# Zoom Plugin

Cross-platform discovery file for agent tools that look for `AGENTS.md`.

## What This Repo Provides

This repository contains a Zoom developer plugin built around `SKILL.md` workflows and supporting reference material.

Primary capabilities:

- choose the right Zoom surface for a use case
- plan Zoom integrations across REST APIs, SDKs, webhooks, OAuth, and MCP
- debug broken Zoom integrations
- build focused Zoom implementations for meetings, bots, chat, phone, contact center, and virtual agent workflows
- provide deep product-specific reference material under `skills/`

## Primary Entry Skills

- `skills/start/SKILL.md` — default routing entry point
- `skills/plan-zoom-product/SKILL.md` — pick the right Zoom developer product
- `skills/plan-zoom-integration/SKILL.md` — turn an idea into an implementation plan
- `skills/setup-zoom-oauth/SKILL.md` — choose the auth model and redirect flow
- `skills/build-zoom-meeting-app/SKILL.md` — implement an embedded or managed meeting app
- `skills/build-zoom-bot/SKILL.md` — implement a meeting bot or recorder
- `skills/debug-zoom/SKILL.md` — isolate the failing integration layer
- `skills/setup-zoom-mcp/SKILL.md` — plan a Zoom MCP workflow for Claude
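
As a rough illustration of how an agent tool might choose among these entry points, here is a minimal routing sketch. The paths come from the list above; the `route` helper, the keywords, and their priority order are hypothetical and are not how `skills/start/SKILL.md` is known to route requests.

```python
import re

# Fallback: the list above names this skill as the default routing entry point.
DEFAULT_SKILL = "skills/start/SKILL.md"

# Hypothetical keywords and ordering; the first matching rule wins.
ROUTES = [
    ({"debug", "broken", "failing"}, "skills/debug-zoom/SKILL.md"),
    ({"oauth", "auth", "redirect"}, "skills/setup-zoom-oauth/SKILL.md"),
    ({"mcp"}, "skills/setup-zoom-mcp/SKILL.md"),
    ({"bot", "recorder"}, "skills/build-zoom-bot/SKILL.md"),
    ({"embed", "embedded"}, "skills/build-zoom-meeting-app/SKILL.md"),
    ({"product"}, "skills/plan-zoom-product/SKILL.md"),
    ({"plan", "idea"}, "skills/plan-zoom-integration/SKILL.md"),
]


def route(request: str) -> str:
    """Hypothetical helper: return the skill path for a free-text request."""
    # Match whole words so that "both" does not trigger the "bot" rule.
    words = set(re.findall(r"[a-z0-9]+", request.lower()))
    for keywords, path in ROUTES:
        if words & keywords:
            return path
    return DEFAULT_SKILL


if __name__ == "__main__":
    print(route("My OAuth redirect is failing"))  # skills/debug-zoom/SKILL.md
```

Debugging keywords are checked first in this sketch, so a failure report that also mentions OAuth goes to the debugging skill rather than the setup skill.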

## Repo Shape

- `.claude-plugin/plugin.json` — Claude plugin manifest
- `.mcp.json` — bundled Zoom MCP server definition
- `skills/` — all plugin skills and supporting references
- `README.md` — user-facing overview
- `CONNECTORS.md` — bundled MCP connector notes
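
A tool that loads this plugin may want to confirm the layout first. The sketch below checks only that the listed paths exist, not that their contents are valid; the `missing_paths` helper is hypothetical, and it assumes the paths are relative to the plugin root.

```python
from pathlib import Path

# Paths taken from the list above, assumed relative to the plugin root.
EXPECTED_FILES = [
    ".claude-plugin/plugin.json",
    ".mcp.json",
    "README.md",
    "CONNECTORS.md",
]
EXPECTED_DIRS = ["skills"]


def missing_paths(root: Path) -> list:
    """Hypothetical helper: list expected entries that are absent under root."""
    missing = [name for name in EXPECTED_FILES if not (root / name).is_file()]
    missing += [name for name in EXPECTED_DIRS if not (root / name).is_dir()]
    return missing


if __name__ == "__main__":
    # Assumes the script is run from the plugin root.
    for name in missing_paths(Path(".")):
        print(f"missing: {name}")
```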

## Usage Notes

- For Claude Code, install or load this repository as a plugin.
- For other agent ecosystems, treat the `skills/` tree as the primary reusable asset.
- Start from the workflow skills; product-specific folders under `skills/` are supporting references.
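
For tools that reuse the `skills/` tree directly, one possible approach is to separate workflow folders from reference folders. This minimal sketch treats the skill folders that `README.md` lists by name as the workflow set and the remaining top-level folders as reference material; the `split_skills` helper is hypothetical.

```python
from pathlib import Path

# Skill folders that README.md lists by name, apart from the reference skills.
WORKFLOW_SKILLS = {
    "start",
    "plan-zoom-product",
    "plan-zoom-integration",
    "setup-zoom-oauth",
    "build-zoom-meeting-app",
    "build-zoom-bot",
    "debug-zoom",
    "setup-zoom-mcp",
    "choose-zoom-approach",
    "design-mcp-workflow",
    "debug-zoom-integration",
}


def split_skills(root: Path) -> tuple:
    """Hypothetical helper: return (workflow, reference) folder names, sorted."""
    skills_dir = root / "skills"
    if not skills_dir.is_dir():
        return [], []
    # Only top-level folders are considered; loose files are ignored.
    names = sorted(p.name for p in skills_dir.iterdir() if p.is_dir())
    workflow = [name for name in names if name in WORKFLOW_SKILLS]
    reference = [name for name in names if name not in WORKFLOW_SKILLS]
    return workflow, reference


if __name__ == "__main__":
    # Assumes the script is run from the plugin root.
    workflow, reference = split_skills(Path("."))
    print("workflow:", workflow)
    print("reference:", reference)
```

An agent could then load the workflow skills up front and read a reference folder only when a task calls for that product.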
