# Changelog

All notable changes to this plugin are documented in this file.

## Unreleased

- aligned the repository with the current Claude plugin structure, which is built around `.claude-plugin/plugin.json`, `skills/`, and `.mcp.json`
- added Claude-facing installation and connector documentation
- converted command-style workflows into `SKILL.md`-based workflows under `skills/`
- bundled the main Zoom MCP server configuration in `.mcp.json`
- removed the Whiteboard MCP server from the set of servers bundled with the plugin
- tightened skill metadata and reduced maintainer-facing wording in user-facing docs
