# Connectors

This plugin works in two modes:

- Standalone: Claude uses only the Zoom skills and reference material bundled with this plugin.
- Supercharged: Claude can also call the Zoom MCP servers defined in [`.mcp.json`](./.mcp.json) for live tool access.

## Included MCP Servers

| Connector | Endpoint | Use For |
|---|---|---|
| `zoom-mcp` | `https://mcp-us.zoom.us/mcp/zoom/streamable` | Zoom-hosted MCP workflows for meetings, recordings, summaries, and meeting assets |
| `zoom-docs-mcp` | `https://mcp.zoom.us/mcp/docs/streamable` | Zoom Docs creation, retrieval, and Markdown-based document workflows |
| `zoom-whiteboard-mcp` | `https://mcp-us.zoom.us/mcp/whiteboard/streamable` | Whiteboard-specific MCP workflows |
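
To show how a row in this table might map to a server definition, here is a minimal sketch that prints one entry. The `mcp_entry` helper is hypothetical, and the `type`/`url`/`headers` layout with a `${VAR}` placeholder is an assumption about the config shape; the bundled [`.mcp.json`](./.mcp.json) remains the source of truth.

```bash
# Hypothetical helper: print a JSON server entry for one connector.
# Arguments: connector name, endpoint URL, name of the token variable.
# Assumption: an HTTP entry whose bearer token is a ${VAR} placeholder.
mcp_entry() {
  # Single quotes keep the ${...} placeholder literal, so no token value is printed.
  printf '"%s": {"type": "http", "url": "%s", "headers": {"Authorization": "Bearer ${%s}"}}\n' \
    "$1" "$2" "$3"
}

mcp_entry zoom-mcp https://mcp-us.zoom.us/mcp/zoom/streamable ZOOM_MCP_ACCESS_TOKEN
```

Referencing the variable name instead of the token value keeps secrets out of files that may be committed.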

## Authentication

The bundled MCP definitions expect bearer tokens in these environment variables:

```bash
export ZOOM_MCP_ACCESS_TOKEN="your_zoom_user_oauth_access_token"
export ZOOM_DOCS_MCP_ACCESS_TOKEN="your_zoom_docs_mcp_access_token"
export ZOOM_WHITEBOARD_MCP_ACCESS_TOKEN="your_zoom_user_oauth_access_token"
```

- `ZOOM_MCP_ACCESS_TOKEN` authenticates requests to the main Zoom MCP server (`zoom-mcp`).
- `ZOOM_DOCS_MCP_ACCESS_TOKEN` authenticates requests to the Zoom Docs MCP server (`zoom-docs-mcp`).
- `ZOOM_WHITEBOARD_MCP_ACCESS_TOKEN` authenticates requests to the Whiteboard MCP server (`zoom-whiteboard-mcp`).
- If one OAuth token includes both the main Zoom MCP scopes and the Zoom Docs MCP scopes, `ZOOM_MCP_ACCESS_TOKEN` and `ZOOM_DOCS_MCP_ACCESS_TOKEN` can use the same value.
- After setting or rotating any of these tokens, restart Claude Code or re-enable the plugin so the MCP connections pick up the new values.
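
Before restarting, it can help to confirm that all three variables are exported in the shell that launches Claude Code. The sketch below is one way to do that; `check_zoom_tokens` is a hypothetical helper, not part of the plugin, and it only checks that each variable is non-empty, not that the token is valid or has the right scopes.

```bash
# Hypothetical helper: report which token variables are exported and non-empty.
# Returns 0 if all three are set, 1 otherwise. Token values are never printed.
check_zoom_tokens() {
  missing=0
  for name in ZOOM_MCP_ACCESS_TOKEN ZOOM_DOCS_MCP_ACCESS_TOKEN ZOOM_WHITEBOARD_MCP_ACCESS_TOKEN; do
    # printenv only sees exported variables, which are the ones child processes inherit.
    if [ -n "$(printenv "$name")" ]; then
      echo "set: $name"
    else
      echo "missing: $name"
      missing=1
    fi
  done
  return "$missing"
}

check_zoom_tokens || echo "Export the missing variables, then restart Claude Code."
```

If a single token carries both scope sets, `export ZOOM_DOCS_MCP_ACCESS_TOKEN="$ZOOM_MCP_ACCESS_TOKEN"` fills the Docs variable from the main one.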

## What You Can Do Without Connectors

- Choose the right Zoom surface for a new integration
- Plan SDK, REST API, webhook, OAuth, and MCP implementations
- Compare the Meeting SDK, Video SDK, Zoom Apps, and REST API
- Debug architecture, auth, event-delivery, and integration mistakes
- Consult the detailed Zoom reference library bundled in `skills/`

## What Connectors Add

- Live MCP tool discovery and execution against Zoom-hosted MCP servers
- Meeting-search, recording-resource, and document workflows against live Zoom data
- Whiteboard-specific tools when `zoom-whiteboard-mcp` is connected
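
Claude Code handles tool discovery itself, but sending the first request by hand can help check that an endpoint and token work together. This is a minimal sketch over the MCP Streamable HTTP transport; the `mcp_discover` helper and the `clientInfo` values are placeholders, and under the MCP specification a server that does not support the requested version responds with an `UnsupportedProtocolVersionError` listing the versions it does support.

```bash
# Hypothetical helper: send an MCP "server/discover" request and print the raw response.
# Arguments: endpoint URL, bearer token.
# The request declares protocol version 2026-07-28 in the header and in _meta.
mcp_discover() {
  # -i includes response headers; Accept lists both JSON and SSE response types.
  curl -sS -i -X POST "$1" \
    -H "Authorization: Bearer $2" \
    -H "Content-Type: application/json" \
    -H "Accept: application/json, text/event-stream" \
    -H "MCP-Protocol-Version: 2026-07-28" \
    -H "Mcp-Method: server/discover" \
    -d '{"jsonrpc":"2.0","id":1,"method":"server/discover","params":{"_meta":{"io.modelcontextprotocol/protocolVersion":"2026-07-28","io.modelcontextprotocol/clientInfo":{"name":"connector-check","version":"0.1.0"},"io.modelcontextprotocol/clientCapabilities":{}}}}'
}

# Only contact the server when a token is available.
if [ -n "${ZOOM_MCP_ACCESS_TOKEN:-}" ]; then
  mcp_discover "https://mcp-us.zoom.us/mcp/zoom/streamable" "$ZOOM_MCP_ACCESS_TOKEN"
fi
```

Under the 2026-07-28 MCP specification, there is no `initialize` handshake or `Mcp-Session-Id` header. Calling `server/discover` is optional, and a client can call `tools/list` directly, sending the protocol version and client capabilities in `_meta` on every request.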

## Notes

- If a command or skill mentions connectors but none are connected, continue in standalone mode using the bundled reference docs.
- If you are unsure which connector is relevant, start with [`/setup-zoom-mcp`](./skills/setup-zoom-mcp/SKILL.md).
