# Contributing to Zoom Developer Platform Agent Skills

Thank you for your interest in contributing! This document provides guidelines for contributing to these Agent Skills.

## Ways to Contribute

You can contribute through any of these channels:

1. Submit a pull request with improvements.
2. Raise an issue on GitHub for bugs, gaps, or enhancement ideas.
3. Reach out on the [Zoom Developer Forum](https://devforum.zoom.us/) with feedback and improvement suggestions for these agent skills.

### 1. Report Issues

- Documentation errors or outdated information
- Missing use cases or scenarios
- Incorrect code examples

### 2. Improve Documentation

- Fix typos and clarify explanations
- Add missing code examples
- Update content for new SDK versions

### 3. Add New Skills

- New use cases
- New platform coverage
- New integration patterns

## Contribution Process

### For Small Changes (typos, clarifications)

1. Fork the repository
2. Make your changes
3. Submit a pull request with a clear description

### For Larger Changes (new use cases, skills)

1. Open an issue first to discuss the proposed change
2. Fork the repository
3. Create a feature branch
4. Follow the skill format guidelines below
5. Submit a pull request

## Skill Format Guidelines

### SKILL.md Structure

```markdown
---
name: skill-name
description: |
  Brief description (1-3 sentences).
  Include when to use this skill.
---

# Skill Title

[Content following the template in PLAN.md]
```
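
As a quick sanity check on this structure, here is a minimal sketch that reports which of the two template keys (`name` and `description`) are missing from a file's frontmatter. The helper `missing_frontmatter_keys` is hypothetical and not part of this repository. It assumes LF line endings and unindented top-level keys, and it is not a full YAML parser.

```python
import re

# The two keys shown in the SKILL.md template.
REQUIRED_KEYS = {"name", "description"}


def missing_frontmatter_keys(text: str) -> list[str]:
    """Hypothetical helper: list required keys absent from the frontmatter."""
    # Assumption: the block opens on the first line and closes with a second "---".
    block = re.match(r"---\n(.*?)\n---(?:\n|$)", text, re.DOTALL)
    if block is None:
        return sorted(REQUIRED_KEYS)
    # Only unindented "key:" lines count, so multi-line values are skipped.
    keys = set(re.findall(r"^([\w-]+):", block.group(1), re.MULTILINE))
    return sorted(REQUIRED_KEYS - keys)


complete = "---\nname: skill-name\ndescription: |\n  Brief description.\n---\n\n# Title\n"
incomplete = "---\nname: skill-name\n---\n\n# Title\n"

print(missing_frontmatter_keys(complete))    # []
print(missing_frontmatter_keys(incomplete))  # ['description']
```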

### Guidelines

1. **Keep SKILL.md under 500 lines** - Move details to `references/`
2. **Max 3 directory levels** - `skill/references/file.md`
3. **Include code examples** - Real, working code developers can use
4. **Document gotchas** - Common mistakes and limitations
5. **Link to official sources** - Prefer Zoom documentation
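
The first two guidelines are mechanical enough to check with a script. This is a minimal sketch, assuming levels are counted as path components from the skill folder down to the file name (so `skill/references/file.md` counts as 3). The helper `check_limits` and the sample file names are hypothetical.

```python
from pathlib import PurePosixPath

MAX_LINES = 500  # SKILL.md must stay under this count
MAX_LEVELS = 3   # assumption: skill/references/file.md counts as 3 levels


def check_limits(files: dict[str, str]) -> list[str]:
    """Hypothetical helper: files maps a path (from the skill folder) to its text."""
    problems = []
    for name, text in files.items():
        path = PurePosixPath(name)
        if len(path.parts) > MAX_LEVELS:
            problems.append(f"{name}: {len(path.parts)} levels (max {MAX_LEVELS})")
        line_count = len(text.splitlines())
        if path.name == "SKILL.md" and line_count >= MAX_LINES:
            problems.append(f"{name}: {line_count} lines (must be under {MAX_LINES})")
    return problems


# Hypothetical sample files.
sample = {
    "rtms/SKILL.md": "line\n" * 500,
    "rtms/references/audio.md": "# Audio\n",
    "rtms/references/deep/extra.md": "# Extra\n",
}

for problem in check_limits(sample):
    print(problem)
# rtms/SKILL.md: 500 lines (must be under 500)
# rtms/references/deep/extra.md: 4 levels (max 3)
```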

### Maintenance Checklist

Use this checklist before merging documentation or skill changes:

1. Confirm you are editing the correct skill or product folder.
2. Keep `SKILL.md` as the entrypoint in every skill directory.
3. If examples include credentials, reference `.env` keys rather than hardcoded values.
4. Never commit machine-local absolute paths or machine-specific endpoints.
5. After moving or renaming docs, update cross-links from the relevant parent `SKILL.md` files.
6. Verify frontmatter stays accurate: `name`, `description`, and any optional fields such as `triggers`, `argument-hint`, or `user-invocable`.
7. Remove dead links and stale product claims after any refactor or version update.
8. Make sure every new markdown file is reachable from at least one parent navigation file.
9. Record deprecations and renames explicitly so future updates can migrate old names without breaking references.
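
Items 3 and 4 can be sketched as follows: examples read credentials by key, and a simple scan flags home-directory paths before merge. The helpers `require_env` and `find_local_paths` are hypothetical. The sketch assumes `.env` has already been loaded into the process environment, and the path patterns cover only common Linux, macOS, and Windows home directories.

```python
import os
import re

# Assumption: these patterns catch common home-directory paths, not all of them.
LOCAL_PATH = re.compile(r"/home/[^/\s]+/|/Users/[^/\s]+/|[A-Za-z]:\\Users\\")


def require_env(key: str) -> str:
    """Hypothetical helper: read a credential by key instead of hardcoding it."""
    value = os.environ.get(key)
    if not value:
        raise RuntimeError(f"Set {key} in your .env file")
    return value


def find_local_paths(text: str) -> list[int]:
    """Hypothetical helper: return 1-based line numbers with machine-local paths."""
    return [
        number
        for number, line in enumerate(text.splitlines(), start=1)
        if LOCAL_PATH.search(line)
    ]


# In a skill example:
#   client_secret = require_env("ZOOM_CLIENT_SECRET")

draft = "See docs/example.md\nRun /home/your-user/project/app.py\n"
print(find_local_paths(draft))  # [2]
```

The scan also matches deliberate placeholders such as `/home/your-user/...`, so treat its output as lines to review rather than as automatic failures.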

### Repository Naming Conventions

- Keep canonical skill folder names aligned with [skills/start/SKILL.md](skills/start/SKILL.md).
- Current canonical folders include:
  - `general`, `rest-api`, `webhooks`, `websockets`, `meeting-sdk`, `video-sdk`, `zoom-apps-sdk`
  - `rtms`, `team-chat`, `ui-toolkit`, `cobrowse-sdk`, `oauth`, `zoom-mcp`
  - `contact-center`, `virtual-agent`, `phone`, `rivet-sdk`, `probe-sdk`
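
A minimal sketch for catching folder names that drift from this list, with the closest canonical name as a suggestion. The helper `unlisted_folders` is hypothetical, and skipping `start` is an assumption based on its role as the reference file. Because the list above may not be exhaustive, a reported name is a prompt to check, not proof of an error.

```python
from difflib import get_close_matches
from typing import Iterable, Optional

CANONICAL = [
    "general", "rest-api", "webhooks", "websockets", "meeting-sdk", "video-sdk",
    "zoom-apps-sdk", "rtms", "team-chat", "ui-toolkit", "cobrowse-sdk", "oauth",
    "zoom-mcp", "contact-center", "virtual-agent", "phone", "rivet-sdk", "probe-sdk",
]
IGNORED = {"start"}  # assumption: the reference folder is not itself checked


def unlisted_folders(names: Iterable[str]) -> dict[str, Optional[str]]:
    """Hypothetical helper: map each unlisted name to its closest canonical name."""
    result = {}
    for name in sorted(set(names) - set(CANONICAL) - IGNORED):
        matches = get_close_matches(name, CANONICAL, n=1)
        result[name] = matches[0] if matches else None
    return result


print(unlisted_folders(["rtms", "start", "meetingsdk"]))
# {'meetingsdk': 'meeting-sdk'}
```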

### Markdown Linking Rules (Required)

- Use real markdown links for local docs (for example: `text -> docs/example.md`).
- Do not use backticks for local doc references if you want them counted in relationship graphs.
- Use repository-relative paths; do not commit machine-local absolute paths (for example `/home/your-user/...`).
- Link every new `.md` file from at least one parent, index, or `SKILL.md` file.
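
These rules can be approximated with a small orphan check: collect every inline link target, then list the files nothing points to. This is a minimal sketch, not the tooling behind the relationship graphs. The helper `find_orphans` and the sample paths are hypothetical. It assumes targets resolve relative to the linking file, and it does not handle reference-style links or skip fenced code blocks.

```python
import posixpath
import re

# Inline links to .md files, with an optional #anchor.
LINK = re.compile(r"\[[^\]]*\]\(([^)\s#]+\.md)(?:#[^)\s]*)?\)")
CODE_SPAN = re.compile(r"`[^`\n]*`")


def find_orphans(docs: dict[str, str], roots: set[str]) -> list[str]:
    """Hypothetical helper: list docs that have no inbound markdown link."""
    linked = set()
    for path, text in docs.items():
        # Backticked references are dropped, so they never count as links.
        for target in LINK.findall(CODE_SPAN.sub("", text)):
            if "://" in target:
                continue  # external URL
            # Assumption: targets resolve relative to the linking file.
            resolved = posixpath.normpath(
                posixpath.join(posixpath.dirname(path), target)
            )
            if resolved != path:  # a self-link is not an inbound link
                linked.add(resolved)
    return sorted(set(docs) - linked - roots)


# Hypothetical sample files.
docs = {
    "skills/rtms/SKILL.md": "See [audio](references/audio.md) and `references/video.md`.",
    "skills/rtms/references/audio.md": "# Audio",
    "skills/rtms/references/video.md": "# Video",
}

print(find_orphans(docs, roots={"skills/rtms/SKILL.md"}))
# ['skills/rtms/references/video.md']
```

Here `video.md` is reported because it is only mentioned in backticks, which is the case the second rule warns about.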

## Using Claude for Contributions

You can use Claude (or other AI assistants) to help create or improve skills.

### Recommended Workflow

1. **Research Phase**
   ```
   Research the official Zoom documentation for [topic].
   Check the developer forum for common issues.
   Find working code examples.
   ```

2. **Drafting Phase**
   ```
   Create a skill following the SKILL.md template.
   Include practical code examples.
   Document known limitations and gotchas.
   ```

3. **Validation Phase**
   ```
   Cross-check all information with official Zoom docs.
   Verify code examples are syntactically correct.
   Ensure links are valid.
   ```
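
Part of the validation phase can be checked without relying on the assistant. This is a minimal sketch that parses each Python example in a draft and reports the ones with syntax errors. The helper `broken_python_blocks` is hypothetical, it assumes triple-backtick fences tagged `python`, and other languages would need their own parser.

```python
import ast
import re
import textwrap

FENCE = "`" * 3
# Assumption: examples use triple-backtick fences tagged "python".
PY_BLOCK = re.compile(
    rf"^[ ]*{FENCE}python\n(.*?)^[ ]*{FENCE}", re.DOTALL | re.MULTILINE
)


def broken_python_blocks(markdown: str) -> list[int]:
    """Hypothetical helper: return 1-based indexes of blocks that fail to parse."""
    broken = []
    for index, code in enumerate(PY_BLOCK.findall(markdown), start=1):
        try:
            # dedent handles fences nested inside list items
            ast.parse(textwrap.dedent(code))
        except SyntaxError:
            broken.append(index)
    return broken


draft = (
    f"{FENCE}python\nprint('ok')\n{FENCE}\n\n"
    f"{FENCE}python\ndef broken(:\n{FENCE}\n"
)
print(broken_python_blocks(draft))  # [2]
```

Parsing never executes the code, so it cannot tell you whether an API call exists; that still needs a check against the official Zoom docs.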

### Claude-Specific Tips

- **Be specific**: Ask "Create a use case for RTMS audio streaming to S3" rather than "write about RTMS"
- **Provide context**: Share relevant existing skills as examples
- **Iterate**: Review drafts and ask for improvements
- **Verify**: Always cross-check AI-generated content with official sources

### What Claude Can Help With

| Task | How Claude Helps |
|------|------------------|
| Research | Search docs, forums, GitHub for information |
| Drafting | Create initial skill content following templates |
| Code examples | Generate working code snippets |
| Cross-referencing | Check consistency across skills |
| Formatting | Ensure markdown is correct |

### What Requires Human Review

| Task | Why Human Review |
|------|------------------|
| Technical accuracy | AI may hallucinate APIs or features |
| Real-world gotchas | These come from actual development experience |
| Business logic | Zoom-specific requirements and policies |
| Security practices | Must be verified against official guidance |

## Quality Standards

### Do

- Verify all claims against official documentation
- Include working, tested code examples
- Document known limitations prominently
- Link to official resources
- Keep examples simple and practical
- Check that moved or renamed docs still have inbound links
- Remove outdated guidance that no longer matches the current plugin structure

### Don't

- Include unverified information
- Speculate about undocumented behavior
- Copy proprietary code without permission
- Include outdated or deprecated APIs without noting their status
- Over-engineer examples

## Code of Conduct

- Be respectful and constructive
- Focus on improving the documentation
- Credit sources appropriately
- Follow Zoom's developer terms of service

## Questions?

- Open a GitHub issue for questions about contributing
- Check existing issues before creating new ones
- Join the [Zoom Developer Forum](https://devforum.zoom.us/) for Zoom-specific questions, feedback, and improvement requests for these agent skills

## License

By contributing, you agree that your contributions will be licensed under the MIT License.
