# Zoom Plugin

A Claude plugin for planning, building, and debugging Zoom integrations. It helps you choose the right Zoom surface, shape an implementation, debug failures, and find the relevant Zoom references without reading the whole doc tree first.

## Installation

Install this directory as a local Claude plugin. The plugin manifest is at [`.claude-plugin/plugin.json`](.claude-plugin/plugin.json) and the bundled Zoom MCP connectors are defined in [`.mcp.json`](.mcp.json).

Before using the bundled MCP servers, export bearer tokens for the Zoom surfaces you want Claude to use:

```bash
export ZOOM_MCP_ACCESS_TOKEN="your_zoom_user_oauth_access_token"
export ZOOM_DOCS_MCP_ACCESS_TOKEN="your_zoom_docs_mcp_access_token"
export ZOOM_WHITEBOARD_MCP_ACCESS_TOKEN="your_zoom_user_oauth_access_token"
```
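
A quick way to confirm the exports took effect is to check them from the shell you launch Claude from. This is a minimal sketch: `check_zoom_tokens` is a hypothetical helper, not part of the plugin, and it only checks that each variable is exported and non-empty, not that the token is valid.

```bash
# Hypothetical helper: report which of the named variables are exported.
# Returns non-zero if any of them is missing or empty.
check_zoom_tokens() {
  missing=0
  for name in "$@"; do
    # printenv only sees exported variables, which is what child processes inherit.
    if [ -n "$(printenv "$name")" ]; then
      echo "set: $name"
    else
      echo "missing: $name"
      missing=1
    fi
  done
  return "$missing"
}
```

Pass only the variables for the surfaces you plan to use, for example `check_zoom_tokens ZOOM_MCP_ACCESS_TOKEN ZOOM_DOCS_MCP_ACCESS_TOKEN`. The helper prints names only, so token values stay out of your terminal output.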

## Slash Workflows

These slash workflows are invoked explicitly and implemented as skills under `skills/`:

| Workflow | Description |
|---|---|
| [`/start`](skills/start/SKILL.md) | Start with a Zoom app idea and get routed to the right product and build path |
| [`/setup-zoom-oauth`](skills/setup-zoom-oauth/SKILL.md) | Choose the auth model, scopes, and redirect flow for a Zoom app |
| [`/build-zoom-meeting-app`](skills/build-zoom-meeting-app/SKILL.md) | Build an embedded or managed Zoom meeting flow |
| [`/build-zoom-bot`](skills/build-zoom-bot/SKILL.md) | Build bots, recorders, and real-time meeting processors |
| [`/debug-zoom`](skills/debug-zoom/SKILL.md) | Triage a broken Zoom integration and isolate the failing layer |
| [`/setup-zoom-mcp`](skills/setup-zoom-mcp/SKILL.md) | Decide when Zoom MCP fits and set up a safe Claude workflow |
| [`/build-zoom-rest-api-app`](skills/rest-api/SKILL.md) | Get routed to Zoom REST endpoints, scopes, and resource patterns |
| [`/build-zoom-meeting-sdk-app`](skills/meeting-sdk/SKILL.md) | Get routed to implementation details for embedded Zoom meetings |
| [`/build-zoom-video-sdk-app`](skills/video-sdk/SKILL.md) | Get routed to implementation details for custom video sessions |
| [`/setup-zoom-webhooks`](skills/webhooks/SKILL.md) | Set up Zoom webhook subscriptions, signature verification, and handlers |
| [`/setup-zoom-websockets`](skills/websockets/SKILL.md) | Set up Zoom WebSocket event delivery when it fits better than webhooks |
| [`/build-zoom-team-chat-app`](skills/team-chat/SKILL.md) | Build Team Chat user or chatbot integrations |
| [`/build-zoom-phone-integration`](skills/phone/SKILL.md) | Build Zoom Phone integrations around Smart Embed, APIs, and events |
| [`/build-zoom-contact-center-app`](skills/contact-center/SKILL.md) | Build Contact Center app, web, or native integrations |
| [`/build-zoom-virtual-agent`](skills/virtual-agent/SKILL.md) | Build Virtual Agent web or mobile wrapper integrations |
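
A workflow name does not always match its directory: `/build-zoom-rest-api-app`, for example, lives in `skills/rest-api/`. The sketch below prints a name-to-file map. It assumes each `SKILL.md` declares a `name:` field in its front matter, and `list_skill_names` is a hypothetical helper.

```bash
# Hypothetical helper: print "<declared name><TAB><file>" for each skill.
list_skill_names() {
  root="${1:-skills}"
  for file in "$root"/*/SKILL.md; do
    # Skip the literal pattern if the glob matched nothing.
    [ -f "$file" ] || continue
    # Assumption: the first line starting with "name:" holds the skill name.
    name=$(sed -n 's/^name:[[:space:]]*//p' "$file" | head -n 1)
    # Print "?" when no name line is found.
    printf '%s\t%s\n' "${name:-?}" "$file"
  done
}
```

Run `list_skill_names` from the plugin root, or pass another skills directory as the first argument.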

## Internal Routing Skills

These skills remain in the plugin as automatic routing helpers. Apart from `start`, which is also exposed as `/start`, they are no longer part of the public slash-command surface:

- [`start`](skills/start/SKILL.md)
- [`plan-zoom-product`](skills/plan-zoom-product/SKILL.md)
- [`plan-zoom-integration`](skills/plan-zoom-integration/SKILL.md)
- [`choose-zoom-approach`](skills/choose-zoom-approach/SKILL.md)
- [`design-mcp-workflow`](skills/design-mcp-workflow/SKILL.md)
- [`debug-zoom-integration`](skills/debug-zoom-integration/SKILL.md)

## Deep References

The plugin also keeps the original product-specific Zoom reference library under `skills/`. These directories are supporting references, not the primary entry point:

- [`skills/general/`](skills/general/)
- [`skills/rest-api/`](skills/rest-api/)
- [`skills/meeting-sdk/`](skills/meeting-sdk/)
- [`skills/video-sdk/`](skills/video-sdk/)
- [`skills/webhooks/`](skills/webhooks/)
- [`skills/websockets/`](skills/websockets/)
- [`skills/oauth/`](skills/oauth/)
- [`skills/zoom-mcp/`](skills/zoom-mcp/)
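
If you want to browse these references yourself, a plain text search is usually enough to find the right file. A minimal sketch, where `search_zoom_refs` is a hypothetical helper and the files are assumed to be plain text:

```bash
# Hypothetical helper: list files under a directory that mention a term.
search_zoom_refs() {
  # -r recurse, -l print file names only, -i ignore case, -F match a fixed string.
  grep -rliF -e "$1" "${2:-skills}" | sort
}
```

For example, `search_zoom_refs "refresh token" skills/oauth` limits the search to the OAuth references.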

## Example Workflows

### Starting from a Zoom app idea

```text
/start Build an internal meeting assistant that joins calls, extracts action items, and stores summaries
```

### Planning a new app

```text
/start Build a React app that lets customers schedule and join Zoom meetings from our product
```

### Debugging a broken webhook

```text
/debug-zoom My Zoom webhook signature verification fails in production but not locally
```
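
For a failure like this, it can help to recompute the signature from a captured request before starting the session. The sketch below assumes Zoom signs `v0:<timestamp>:<body>` with HMAC-SHA256 keyed by the webhook secret token, sends the timestamp in `x-zm-request-timestamp`, and sends the result as `v0=<hex>` in `x-zm-signature`. Confirm that scheme against [`skills/webhooks/`](skills/webhooks/). The `zoom_webhook_signature` name is hypothetical, and `openssl` must be installed.

```bash
# Hypothetical helper: recompute the expected signature for a captured request.
# Usage: zoom_webhook_signature SECRET TIMESTAMP BODY_FILE
zoom_webhook_signature() {
  secret="$1"
  timestamp="$2"
  body_file="$3"
  # Assumption: the signed message is "v0:<timestamp>:<body>", byte for byte.
  # awk keeps the last field, which is the hex digest in openssl's output.
  digest=$( { printf 'v0:%s:' "$timestamp"; cat "$body_file"; } \
    | openssl dgst -sha256 -hmac "$secret" \
    | awk '{print $NF}')
  printf 'v0=%s\n' "$digest"
}
```

Any change to the body bytes, even whitespace, produces a different signature, so a proxy or JSON parser that rewrites the payload in production is worth ruling out. The secret is passed on the command line here, so keep this to local debugging.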

### Designing an MCP flow

```text
/setup-zoom-mcp I want Claude to search meetings, pull recording resources, and create follow-up docs
```

## Connectors

See [CONNECTORS.md](CONNECTORS.md). The plugin works standalone using only the bundled skills. When the Zoom MCP servers defined in [`.mcp.json`](.mcp.json) are available, Claude can also call them to work with Zoom directly.
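
To see which environment variables the connectors expect, you can read them out of the config file. This sketch assumes `.mcp.json` refers to tokens with `${VAR}` placeholders; `list_mcp_env_vars` is a hypothetical helper.

```bash
# Hypothetical helper: print each environment variable referenced in an MCP config.
list_mcp_env_vars() {
  # Assumption: variables appear as ${NAME}. Match "${NAME", drop the
  # leading "${" with cut, then remove duplicates.
  grep -oE '\$\{[A-Za-z_][A-Za-z0-9_]*' "${1:-.mcp.json}" | cut -c3- | sort -u
}
```

Run `list_mcp_env_vars` from the plugin root and compare the output with the tokens you exported during installation.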

## Cross-Platform Notes

This repo is packaged primarily as a Claude plugin, but it also includes [AGENTS.md](AGENTS.md) for agent ecosystems that use a repo-level discovery file. In either case, the reusable core is the `skills/` tree and its `SKILL.md` files.

## Structure

```text
Zoom Plugin/
├── .claude-plugin/plugin.json
├── .mcp.json
├── AGENTS.md
├── CONNECTORS.md
├── skills/
│   ├── plan-zoom-product/
│   ├── plan-zoom-integration/
│   ├── debug-zoom/
│   ├── setup-zoom-mcp/
│   ├── start/
│   ├── choose-zoom-approach/
│   ├── setup-zoom-oauth/
│   ├── build-zoom-meeting-app/
│   ├── build-zoom-bot/
│   ├── design-mcp-workflow/
│   ├── debug-zoom-integration/
│   └── ... existing Zoom reference skills
└── README.md
```
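
After copying or moving the plugin, a short check can confirm this layout is intact. A minimal sketch: `check_plugin_layout` is a hypothetical helper that tests only whether the files exist, and it covers the skills named in the tree rather than the full reference library.

```bash
# Hypothetical helper: report expected plugin files that are missing.
# Returns non-zero if anything is missing.
check_plugin_layout() {
  root="${1:-.}"
  rc=0
  # Manifest, connector config, and top-level docs.
  for entry in .claude-plugin/plugin.json .mcp.json CONNECTORS.md README.md; do
    [ -f "$root/$entry" ] || { echo "missing: $entry"; rc=1; }
  done
  # Each skill named in the tree should have a SKILL.md.
  for skill in plan-zoom-product plan-zoom-integration debug-zoom \
      setup-zoom-mcp start choose-zoom-approach setup-zoom-oauth \
      build-zoom-meeting-app build-zoom-bot design-mcp-workflow \
      debug-zoom-integration; do
    [ -f "$root/skills/$skill/SKILL.md" ] \
      || { echo "missing: skills/$skill/SKILL.md"; rc=1; }
  done
  return "$rc"
}
```

Running `check_plugin_layout` from the plugin root prints nothing when every listed file is present.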

## License

MIT
