---
name: build-zoom-bot
description: Build a Zoom meeting bot, recorder, or real-time media workflow. Use when joining meetings programmatically, processing live media or transcripts, or combining Meeting SDK, RTMS, and backend services.
---

# /build-zoom-bot

Use this skill for automation that joins meetings, captures media, or reacts to live session data.

## Covers

- Bot architecture
- Meeting join strategy
- Real-time media and transcript handling
- Backend orchestration
- Storage, post-processing, and event flow design
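
One way to connect these areas is to model each bot session as a small state machine. This is a minimal sketch, not a Zoom API: the state names, event names, and `advance` helper are hypothetical, and real SDK callbacks or webhook events would need to be mapped onto them.

```python
from enum import Enum


class State(Enum):
    # Hypothetical session states, not Zoom SDK status values.
    IDLE = "idle"
    JOINING = "joining"
    STREAMING = "streaming"
    POST_PROCESSING = "post_processing"
    DONE = "done"
    FAILED = "failed"


# (current state, hypothetical event name) -> next state
TRANSITIONS = {
    (State.IDLE, "join_requested"): State.JOINING,
    (State.JOINING, "joined"): State.STREAMING,
    (State.JOINING, "join_denied"): State.FAILED,
    # A dropped connection returns to JOINING so the bot can retry.
    (State.STREAMING, "disconnected"): State.JOINING,
    # The meeting can end while the bot is streaming or rejoining.
    (State.STREAMING, "meeting_ended"): State.POST_PROCESSING,
    (State.JOINING, "meeting_ended"): State.POST_PROCESSING,
    (State.POST_PROCESSING, "stored"): State.DONE,
}


def advance(state: State, event: str) -> State:
    """Return the next state; events not valid in this state leave it unchanged."""
    return TRANSITIONS.get((state, event), state)
```

Because unmatched events leave the state unchanged, a duplicate `meeting_ended` does not restart post-processing.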

## Workflow

1. Clarify whether the bot needs to join, observe, transcribe, summarize, or act.
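2. Route to Meeting SDK and RTMS as the core implementation path: Meeting SDK when the bot must join as a participant, RTMS when it needs live media or transcript streams.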
3. When needed, add the REST API for meeting and resource management, and Webhooks for asynchronous events.
4. Call out environment and lifecycle constraints early, such as where the bot runs and how it handles joining, disconnects, and meeting end.
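
Steps 1 to 3 can be sketched as a lookup from requirements to the skills listed under Primary References. The `route` function, its parameters, and the mapping itself are assumptions for illustration, including the choice of `scribe` for transcription that does not need to be live.

```python
# Goals named in step 1.
VALID_GOALS = {"join", "observe", "transcribe", "summarize", "act"}


def route(
    goals: set,
    live: bool,
    manage_resources: bool = False,
    async_events: bool = False,
) -> list:
    """Hypothetical helper: pick reference skills for a bot's requirements."""
    unknown = goals - VALID_GOALS
    if unknown:
        raise ValueError(f"unknown goals: {sorted(unknown)}")

    needs_text = bool(goals & {"transcribe", "summarize"})
    skills = []
    # Assumption: joining or acting in the meeting needs a participant.
    if goals & {"join", "act"}:
        skills.append("meeting-sdk")
    # Assumption: observing, or producing text live, needs a media stream.
    if "observe" in goals or (needs_text and live):
        skills.append("rtms")
    # Assumption: text that is not needed live goes through batch transcription.
    if needs_text and not live:
        skills.append("scribe")
    if manage_resources:
        skills.append("rest-api")
    if async_events:
        skills.append("webhooks")
    return skills


print(route({"join", "transcribe"}, live=True, async_events=True))
# ['meeting-sdk', 'rtms', 'webhooks']
```

The `live` flag forces an early choice between batch transcription and live media.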

## Primary References

- [meeting-sdk](../meeting-sdk/SKILL.md)
- [rtms](../rtms/SKILL.md)
- [scribe](../scribe/SKILL.md)
- [rest-api](../rest-api/SKILL.md)
- [webhooks](../webhooks/SKILL.md)

## Common Mistakes

- Treating batch transcription and live media as the same workflow
- Designing the bot before defining who authorizes it to join and which auth model it uses
- Forgetting post-meeting storage and retry behavior
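
For the storage and retry mistake, a minimal sketch combines deduplication by key with exponential backoff. The `store_once` function, the `write` callback, the in-memory `seen` set, and the retry defaults are all hypothetical, and the sketch assumes storage failures surface as `OSError`.

```python
import time


def store_once(key, payload, write, seen, attempts=3, base_delay=0.5, sleep=time.sleep):
    """Hypothetical helper: write payload once per key, retrying on OSError.

    Returns True if the payload was written, False if the key was already stored.
    """
    if attempts < 1:
        raise ValueError("attempts must be at least 1")
    if key in seen:
        return False  # Duplicate request: skip the write.

    for attempt in range(attempts):
        try:
            write(key, payload)
        except OSError:  # Assumption: covers connection errors and timeouts.
            if attempt == attempts - 1:
                raise  # Out of attempts: let the caller requeue or alert.
            sleep(base_delay * 2 ** attempt)  # Delay doubles after each failure.
        else:
            seen.add(key)  # Mark as stored only after a successful write.
            return True
```

An in-memory set is lost on restart and is not shared across workers, so a deployed bot would likely need a durable record of stored keys.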
