---
name: build-zoom-meeting-app
description: Build or embed a Zoom meeting flow. Use when implementing Meeting SDK joins, web or mobile meeting embeds, meeting lifecycle flows, or when deciding between Meeting SDK and Video SDK.
---

# /build-zoom-meeting-app

Use this skill for embedded meeting experiences and meeting lifecycle implementation.

## Covers

- Meeting SDK selection and platform routing
- Join and authentication planning
- Meeting creation and join flow design
- Web vs native platform considerations
- Meeting SDK vs Video SDK boundary decisions

## Workflow

1. Confirm whether the user wants a Zoom meeting or a custom video session.
2. Route to Meeting SDK for actual Zoom meetings, or to Video SDK for a custom video session.
3. Pull in the references for the target platform (web or native) and check its SDK constraints early.
4. Add REST API only for meeting creation, resource management, or reporting.
5. Add webhooks only when the use case explicitly needs event notifications, and RTMS (Realtime Media Streams) only when it needs live meeting media.
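
The steps above can be sketched as a small routing function that picks one SDK and adds other references only on demand. `Needs`, its fields, and `route` are hypothetical names for illustration, and the platform lookup in step 3 is left out.

```python
from dataclasses import dataclass


@dataclass(frozen=True)
class Needs:
    """Hypothetical summary of what the user asked for."""

    zoom_meeting: bool              # False means a custom video session.
    manage_resources: bool = False  # Creation, resource management, or reporting.
    events: bool = False            # Assumed trigger for webhooks.
    live_media: bool = False        # Assumed trigger for RTMS.


def route(needs: Needs) -> list[str]:
    """Hypothetical router: return the reference skills to load, SDK first."""
    refs = ["meeting-sdk" if needs.zoom_meeting else "video-sdk"]
    if needs.manage_resources:
        refs.append("rest-api")
    if needs.events:
        refs.append("webhooks")
    if needs.live_media:
        refs.append("rtms")
    return refs


print(route(Needs(zoom_meeting=True, manage_resources=True)))
# ['meeting-sdk', 'rest-api']
```

Every optional field defaults to `False`, so a plain embed loads only the SDK reference.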

## Primary References

- [meeting-sdk](../meeting-sdk/SKILL.md)
- [rest-api](../rest-api/SKILL.md)
- [webhooks](../webhooks/SKILL.md)
- [rtms](../rtms/SKILL.md)
- [video-sdk](../video-sdk/SKILL.md)

## Common Mistakes

- Using Video SDK to embed standard Zoom meetings
- Mixing resource-management APIs into the core join flow when the join does not depend on them
- Deferring platform-specific SDK constraints until after the flow is designed
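
One way to avoid the second mistake is to create the meeting in its own step, store the result, and let the join path read only stored values. This is a minimal sketch: the base URL, the `/users/me/meetings` path, and the `topic`, `id`, and `password` fields are assumptions to confirm against [rest-api](../rest-api/SKILL.md). Both function names and the keys returned by `join_params` are hypothetical.

```python
import json
import urllib.request

API_BASE = "https://api.zoom.us/v2"  # Assumed base URL.


def build_create_meeting_request(access_token: str, topic: str) -> urllib.request.Request:
    """Hypothetical creation step: builds the REST request without sending it."""
    return urllib.request.Request(
        f"{API_BASE}/users/me/meetings",  # Assumed endpoint path.
        data=json.dumps({"topic": topic}).encode("utf-8"),
        headers={
            "Authorization": f"Bearer {access_token}",
            "Content-Type": "application/json",
        },
        method="POST",
    )


def join_params(stored_meeting: dict, display_name: str, signature: str) -> dict:
    """Hypothetical join step: reads stored values and makes no REST calls."""
    # Input fields and output keys are assumptions; map them to the platform SDK.
    return {
        "meeting_number": str(stored_meeting["id"]),
        "passcode": stored_meeting.get("password", ""),
        "display_name": display_name,
        "signature": signature,
    }
```

Because `join_params` needs no access token, an expired REST credential cannot block a join to a meeting that was already created and stored.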
