---
name: choose-zoom-approach
description: Choose the right Zoom architecture for a use case. Use when deciding between REST API, Webhooks, WebSockets, Meeting SDK, Video SDK, Zoom Apps SDK, Zoom MCP, RTMS, Phone, Contact Center, Virtual Agent, or a hybrid approach.
user-invocable: false
---

# Choose Zoom Approach

Pick the smallest Zoom surface that correctly solves the problem, then add only the supporting components that the use case requires.

## Decision Framework

| Problem Type | Primary Zoom Surface |
|---|---|
| Deterministic backend automation, account management, reporting, scheduled jobs | [rest-api](../rest-api/SKILL.md) |
| Event delivery to your backend | [webhooks](../webhooks/SKILL.md) or [websockets](../websockets/SKILL.md) |
| Zoom meetings embedded in your app | [meeting-sdk](../meeting-sdk/SKILL.md) |
| Fully custom video experience | [video-sdk](../video-sdk/SKILL.md) |
| App that runs inside the Zoom client | [zoom-apps-sdk](../zoom-apps-sdk/SKILL.md) |
| AI-agent tool workflows over Zoom data | [zoom-mcp](../zoom-mcp/SKILL.md) |
| Real-time media extraction or meeting bots | [rtms](../rtms/SKILL.md) plus [meeting-sdk](../meeting-sdk/SKILL.md) when needed |
| Phone workflows | [phone](../phone/SKILL.md) |
| Contact Center or Virtual Agent flows | [contact-center](../contact-center/SKILL.md) or [virtual-agent](../virtual-agent/SKILL.md) |
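
The table can be sketched as a lookup, which makes it explicit which rows offer alternatives and which row has an optional add-on. This is a minimal sketch: the surface names come from the table, while the problem-type keys, `Route`, `ROUTES`, and `route_for` are hypothetical names introduced for illustration.

```python
from dataclasses import dataclass


@dataclass(frozen=True)
class Route:
    """Hypothetical record for one row of the decision table."""

    options: tuple[str, ...]  # alternatives for the primary surface; pick one
    optional: tuple[str, ...] = ()  # supporting surfaces, added only when needed


# The keys are hypothetical labels; the surface names mirror the table.
ROUTES = {
    "backend_automation": Route(("rest-api",)),
    "event_delivery": Route(("webhooks", "websockets")),
    "embedded_meetings": Route(("meeting-sdk",)),
    "custom_video": Route(("video-sdk",)),
    "in_client_app": Route(("zoom-apps-sdk",)),
    "agent_tools": Route(("zoom-mcp",)),
    "realtime_media": Route(("rtms",), optional=("meeting-sdk",)),
    "phone": Route(("phone",)),
    "contact_center": Route(("contact-center", "virtual-agent")),
}


def route_for(problem_type: str) -> Route:
    """Return the matching row, or fail loudly instead of guessing a surface."""
    try:
        return ROUTES[problem_type]
    except KeyError:
        raise ValueError(f"unknown problem type: {problem_type}") from None


print(route_for("event_delivery").options)  # ('webhooks', 'websockets')
print(route_for("realtime_media").optional)  # ('meeting-sdk',)
```

Keeping `optional` separate from `options` keeps the default answer small: a supporting surface is added only when the use case calls for it.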

## Guardrails

- Do not recommend Video SDK when the user needs Zoom meeting semantics; Video SDK sessions are separate from Zoom meetings.
- Do not recommend Meeting SDK when the user needs a fully custom session product.
- Do not give MCP-only guidance for deterministic backend automation; keep `rest-api` in the plan.
- Prefer hybrid `rest-api + zoom-mcp` when the user needs both stable system actions and AI-driven discovery.
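
These guardrails can be sketched as checks run against a draft plan. This is a minimal sketch that assumes the user's needs have already been reduced to boolean flags; `Needs`, its fields, `guardrail_findings`, and the message strings are hypothetical.

```python
from dataclasses import dataclass


@dataclass(frozen=True)
class Needs:
    """Hypothetical summary of what the user asked for."""

    meeting_semantics: bool = False
    custom_session: bool = False
    deterministic_automation: bool = False
    ai_discovery: bool = False


def guardrail_findings(needs: Needs, plan: set[str]) -> list[str]:
    """Return one message per guardrail the plan trips; empty means none."""
    findings = []
    if needs.meeting_semantics and "video-sdk" in plan:
        findings.append("video-sdk chosen for meeting semantics")
    if needs.custom_session and "meeting-sdk" in plan:
        findings.append("meeting-sdk chosen for a custom session product")
    # Assumption: "MCP-only" means zoom-mcp is present and rest-api is not.
    if needs.deterministic_automation and "zoom-mcp" in plan and "rest-api" not in plan:
        findings.append("MCP-only plan for deterministic automation")
    # The hybrid rule is a preference, so it is worded as a suggestion.
    if needs.deterministic_automation and needs.ai_discovery:
        if not {"rest-api", "zoom-mcp"} <= plan:
            findings.append("prefer hybrid rest-api + zoom-mcp")
    return findings


both = Needs(deterministic_automation=True, ai_discovery=True)
print(len(guardrail_findings(both, {"zoom-mcp"})))  # 2
print(guardrail_findings(both, {"rest-api", "zoom-mcp"}))  # []
```

If both `meeting_semantics` and `custom_session` are set, either SDK is flagged. Treat that as a cue to raise the tradeoff with the user rather than picking one silently.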

## What To Produce

- One recommended path, named by its primary surface
- The minimum supporting components that path requires
- Hard constraints and tradeoffs of that path
- The immediate next implementation step
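
One way to keep an answer to these four parts is to give it a fixed shape. This is a minimal sketch: `Recommendation`, its fields, the output labels, and the sample reporting scenario are hypothetical.

```python
from dataclasses import dataclass


@dataclass(frozen=True)
class Recommendation:
    """Hypothetical shape for the four outputs listed above."""

    path: str  # a single string, so only one path is recommended
    supporting: tuple[str, ...]
    constraints: tuple[str, ...]
    next_step: str

    def render(self) -> str:
        """Format the recommendation as four labeled lines."""
        return "\n".join([
            f"Path: {self.path}",
            f"Supporting: {', '.join(self.supporting) or 'none'}",
            f"Constraints: {'; '.join(self.constraints) or 'none'}",
            f"Next step: {self.next_step}",
        ])


# Hypothetical scenario: a scheduled reporting job with no AI-driven discovery.
example = Recommendation(
    path="rest-api",
    supporting=(),
    constraints=("no event delivery", "data is only as fresh as the last run"),
    next_step="List the report data the job needs",
)
print(example.render())
```

An empty `supporting` tuple renders as `none`, which shows that leaving out extra components was a deliberate choice.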
