# Cobrowse 5-Minute Preflight Runbook

Run this checklist before deep debugging. It catches the most common Cobrowse failures quickly.

## Skill Doc Standard Note

- The standard entrypoint for an agent skill is `SKILL.md`.
- This runbook is a recommended operational convention, not a required skill file.
- `SKILL.md` also serves, by convention, as the navigation point for larger skill docs.

## 1) Confirm Two-Role Model

- The customer role (`role_type=1`) starts the session.
- The agent role (`role_type=2`) joins the session.

If your demo uses only one generic role, expect the join step to break.
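
One way to keep the two roles separate is to map each role name to its `role_type` explicitly and reject anything else. This is a minimal sketch: the values `1` and `2` come from this runbook, while the helper name `role_type_for` and the role strings it accepts are hypothetical.

```bash
# Hypothetical helper: print the role_type value for a role name.
role_type_for() {
  case "$1" in
    customer) echo 1 ;; # starts the session
    agent)    echo 2 ;; # joins the session
    *)
      # No default role: fail so a generic role never gets a token.
      echo "unknown role: $1" >&2
      return 1
      ;;
  esac
}

role_type_for customer # prints 1
role_type_for agent    # prints 2
```

Failing on unknown input surfaces a one-role demo at token time instead of at join time.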

## 2) Confirm PIN Source of Truth

- Use the PIN from the customer SDK event `pincode_updated` as the only user-facing PIN.
- The agent must join with that same PIN.
- Do not show provisional or debug PIN values from backend records.

Common symptom of a wrong PIN source: `Pincode is not found` / error `30308`.
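
To confirm the PIN source, compare the PIN the agent typed with the one the customer SDK emitted. This sketch assumes your customer page logs each event as a `pincode_updated <pin>` line and that the latest such line holds the current PIN. That log format and the `check_pin` helper are hypothetical.

```bash
# Hypothetical helper: compare the agent's PIN ($1) with the event log on stdin.
check_pin() {
  local agent_pin="$1" event_pin
  # Assumed log format: "pincode_updated <pin>". The last matching line wins.
  event_pin=$(awk '$1 == "pincode_updated" { pin = $2 } END { print pin }')

  if [ -z "$event_pin" ]; then
    echo "FAIL: no pincode_updated event found"
    return 1
  fi
  # String comparison, so leading zeros are significant.
  if [ "$event_pin" != "$agent_pin" ]; then
    echo "FAIL: agent used $agent_pin, SDK emitted $event_pin"
    return 1
  fi
  echo "OK: PIN matches"
}

# Usage (hypothetical file and PIN): check_pin 012345 < customer.log
```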

## 3) Confirm JWT Claims

- Sign JWTs on the backend only.
- Use the required claim names exactly (for example `user_id`, not a custom alias).
- Use the SDK Key to identify your app in the SDK token; keep the SDK Secret server-side.

If claim names are wrong, the token is rejected before any session logic runs.
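
Claim names can be checked locally by decoding the token's payload segment. The sketch below only inspects names and does not verify the signature. The helpers `jwt_payload` and `check_claims` and the `CUSTOMER_JWT` variable are hypothetical, and the two claims in the usage line are not the full required set.

```bash
# Hypothetical helper: print the decoded payload (second segment) of a JWT.
jwt_payload() {
  local segment
  # Convert the base64url alphabet to standard base64.
  segment=$(printf '%s' "$1" | cut -d. -f2 | tr '_-' '/+')
  # JWT segments omit padding, so restore it before decoding.
  while [ $(( ${#segment} % 4 )) -ne 0 ]; do segment="${segment}="; done
  printf '%s' "$segment" | base64 -d
}

# Hypothetical helper: report each named claim that is absent from the token.
check_claims() {
  local payload claim missing=0
  payload=$(jwt_payload "$1")
  shift
  for claim in "$@"; do
    # Text match on "name": which assumes a flat JSON payload.
    if ! printf '%s' "$payload" | grep -Eq "\"$claim\"[[:space:]]*:"; then
      echo "missing claim: $claim"
      missing=1
    fi
  done
  return "$missing"
}

# Usage (CUSTOMER_JWT is hypothetical): check_claims "$CUSTOMER_JWT" role_type user_id
```

A token that carries an alias such as `userId` is reported as missing `user_id`. If every name is present and the token is still rejected, check the signing secret next.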

## 4) Confirm Session Order

Recommended sequence:

1. The customer gets a customer JWT and starts the session.
2. The PIN is generated on the customer side (`pincode_updated`).
3. The agent gets an agent JWT and joins with that PIN.

Starting the agent flow before the customer session is active often causes join failures.
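
The sequence above can be checked against a time-ordered log as a small state machine. This sketch assumes one event name at the start of each line. Only `pincode_updated` is an SDK event named in this runbook; `customer_started`, `agent_join`, and `check_order` are hypothetical names you would log or define yourself.

```bash
# Hypothetical helper: read time-ordered events on stdin and check the sequence.
check_order() {
  awk '
    # customer_started and agent_join are assumed app-level log markers.
    $1 == "customer_started" && step == 0 { step = 1 }
    $1 == "pincode_updated"  && step == 1 { step = 2 }
    $1 == "agent_join" { if (step < 2) early = 1; else step = 3 }
    END {
      if (early)     { print "FAIL: agent joined before a PIN was issued"; exit 1 }
      if (step != 3) { print "FAIL: sequence incomplete"; exit 1 }
      print "OK: session order is valid"
    }
  '
}

# Usage (hypothetical file): check_order < session.log
```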

## 5) Confirm Distribution Pattern

- CDN path: customer SDK plus the Zoom-hosted agent desk iframe.
- npm path: custom integration (Bring Your Own PIN, or BYOP, mode is required for custom PIN control).

If you use the npm agent integration without accounting for BYOP, expect the customer and agent flows to mismatch.
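
A deploy script can flag the risky combination early. This is a rough sketch: `check_distribution` and its two inputs (distribution path, BYOP flag) are hypothetical values from your own config, not Zoom settings.

```bash
# Hypothetical helper: $1 is "cdn" or "npm", $2 is "yes" when BYOP is enabled.
check_distribution() {
  case "$1:$2" in
    cdn:*)   echo "OK: customer SDK + Zoom-hosted agent desk iframe" ;;
    npm:yes) echo "OK: custom integration with BYOP" ;;
    npm:*)
      # npm without BYOP gives no custom PIN control.
      echo "WARN: npm path without BYOP"
      return 1
      ;;
    *)
      echo "FAIL: unknown distribution: $1"
      return 1
      ;;
  esac
}

check_distribution npm yes # prints "OK: custom integration with BYOP"
```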

## 6) Confirm Browser and Security Constraints

- HTTPS required (except loopback/local dev).
- CSP/CORS must allow Zoom domains.
- Third-party cookie/privacy settings can affect reconnect behavior.

Do not treat extension/adblock warnings as root cause until API/session checks fail.
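
The HTTPS and CSP constraints can be spot-checked from a terminal. In this sketch, `check_origin` and `check_csp` are hypothetical helpers, and `zoom.us` in the usage line is an assumed domain; use the allowlist from Zoom's documentation for your deployment.

```bash
# Hypothetical helper: accept HTTPS, or plain HTTP on localhost/127.0.0.1 only.
check_origin() {
  case "$1" in
    https://*) echo "OK: https" ;;
    http://localhost | http://localhost[/:]* | http://127.0.0.1 | http://127.0.0.1[/:]*)
      echo "OK: loopback" ;;
    *) echo "FAIL: HTTPS required"; return 1 ;;
  esac
}

# Hypothetical helper: read response headers on stdin, look for domain $1 in the CSP.
check_csp() {
  local csp
  csp=$(grep -i '^content-security-policy:' || true)
  case "$csp" in
    "")      echo "INFO: no CSP header" ;;
    *"$1"*)  echo "OK: CSP mentions $1" ;;
    *)       echo "FAIL: CSP does not mention $1"; return 1 ;;
  esac
}

# Usage (zoom.us is an assumed domain):
#   check_origin "$COBROWSE_BASE_URL"
#   curl -sS -D - -o /dev/null "$COBROWSE_BASE_URL/customer" | check_csp zoom.us
```

The CSP check is a substring match on the header. It does not confirm that the domain sits in the right directive, and it misses policies set in a `<meta>` tag.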

## 7) Quick Checks (Backend + UI)

- The backend config endpoint returns the expected credential flags.
- The customer page shows a single Support PIN, taken from the `pincode_updated` SDK event.
- The agent page joins with the same Support PIN and returns an actionable response (not a generic 404).

### Copy/Paste Validation Commands

```bash
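# Set COBROWSE_BASE_URL (no trailing slash) first.
# -sS hides progress but shows errors; -i includes response headers.
curl -sS -i "$COBROWSE_BASE_URL/customer"
curl -sS -i "$COBROWSE_BASE_URL/agent"
curl -sS -i "$COBROWSE_BASE_URL/api/config"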
```

Expected: the customer and agent pages load, and the config endpoint returns valid JSON containing the credential flags.
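
For a pass/fail summary instead of raw responses, the same three requests can be looped. This sketch assumes any 2xx status (after redirects) counts as healthy; the `preflight` helper is hypothetical and does not inspect response bodies.

```bash
# Hypothetical helper: print one status line per endpoint, return 1 if any fail.
preflight() {
  local base="$1" endpoint code failed=0
  for endpoint in /customer /agent /api/config; do
    # -L follows redirects; -w prints only the final HTTP status code.
    code=$(curl -sS -L -o /dev/null -w '%{http_code}' "$base$endpoint") || code=000
    case "$code" in
      2??) echo "OK $endpoint $code" ;;              # assumed healthy range
      *)   echo "FAIL $endpoint $code"; failed=1 ;;  # 000 means curl itself failed
    esac
  done
  return "$failed"
}

# Usage: preflight "$COBROWSE_BASE_URL"
```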

## 8) Fast Decision Tree

- **Invalid token** -> check JWT claim names and the signing secret.
- **Agent cannot find PIN** -> check the PIN source and the session order.
- **Session drops on refresh** -> check the reconnection window and browser privacy/cookie settings.
- **Works locally, fails in production** -> check HTTPS, CSP/CORS, and reverse proxy paths.
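
The decision tree can be sketched as a lookup from symptom text to next check. Only `Pincode is not found` and `30308` are error values quoted in this runbook; the other keywords and the `triage` helper are assumptions, not exact Zoom error strings.

```bash
# Hypothetical helper: map free-form symptom text to the next check.
triage() {
  local symptom
  # Lowercase the input so matching ignores case.
  symptom=$(printf '%s' "$1" | tr '[:upper:]' '[:lower:]')
  case "$symptom" in
    *"invalid token"*)      echo "check JWT claim names and signing secret" ;;   # assumed keyword
    *pincode* | *30308*)    echo "check PIN source and session order" ;;
    *refresh*)              echo "check reconnection window and browser privacy/cookies" ;; # assumed keyword
    *prod*)                 echo "check HTTPS, CSP/CORS, reverse proxy paths" ;; # assumed keyword
    *)                      echo "no match: run steps 1-7 in order" ;;
  esac
}

triage "Pincode is not found" # prints "check PIN source and session order"
```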
