---
name: zoom-cobrowse-sdk
description: "Reference skill for Zoom Cobrowse SDK. Use after routing to a collaborative-support workflow when implementing browser co-browsing, annotation tools, privacy masking, remote assist, or PIN-based session sharing."
user-invocable: false
triggers:
  - "cobrowse"
  - "co-browse"
  - "collaborative browsing"
  - "agent assist"
  - "customer support screen share"
  - "zoom cobrowse"
---

# Zoom Cobrowse SDK - Web Development

Background reference for collaborative browsing on the web with Zoom Cobrowse SDK. Use this after the support workflow is clear and you need implementation detail.

**Official Documentation**: https://developers.zoom.us/docs/cobrowse-sdk/  
**API Reference**: https://marketplacefront.zoom.us/sdk/cobrowse/  
**Quickstart Repository**: https://github.com/zoom/CobrowseSDK-Quickstart  
**Auth Endpoint Sample**: https://github.com/zoom/cobrowsesdk-auth-endpoint-sample

## Quick Links

**New to Cobrowse SDK? Follow this path:**

1. **[Get Started Guide](get-started.md)** - Complete setup from credentials to first session
2. **[Session Lifecycle](concepts/session-lifecycle.md)** - Understand the customer and agent flows
3. **[JWT Authentication](concepts/jwt-authentication.md)** - Token generation and security
4. **[Customer Integration](examples/customer-integration.md)** - Integrate SDK into your website
5. **[Agent Integration](examples/agent-integration.md)** - Set up agent portal (iframe or npm)

**Core Concepts:**
- **[Two Roles Pattern](concepts/two-roles-pattern.md)** - Customer vs Agent architecture
- **[Session Lifecycle](concepts/session-lifecycle.md)** - PIN generation, connection, reconnection
- **[JWT Authentication](concepts/jwt-authentication.md)** - SDK Key vs API Key, role_type, claims
- **[Distribution Methods](concepts/distribution-methods.md)** - CDN vs npm (BYOP)

**Features:**
- **[Annotation Tools](examples/annotations.md)** - Drawing, highlighting, pointer tools
- **[Privacy Masking](examples/privacy-masking.md)** - Hide sensitive fields from agents
- **[Remote Assist](examples/remote-assist.md)** - Agent can scroll customer's page
- **[Multi-Tab Persistence](examples/multi-tab-persistence.md)** - Session continues across tabs
- **[BYOP Mode](examples/byop-custom-pin.md)** - Bring Your Own PIN with npm integration

**Troubleshooting:**
- **[Common Issues](troubleshooting/common-issues.md)** - Quick diagnostics and solutions
- **[Error Codes](troubleshooting/error-codes.md)** - Complete error reference
- **[CORS and CSP](troubleshooting/cors-csp.md)** - Cross-origin and security policy configuration
- **[Browser Compatibility](troubleshooting/browser-compatibility.md)** - Supported browsers and limitations
- **[5-Minute Runbook](RUNBOOK.md)** - Fast preflight checks before deep debugging

**Reference:**
- **[API Reference](references/api-reference.md)** - Complete SDK methods and events
- **[Settings Reference](references/settings-reference.md)** - All initialization settings
- **Integrated Index** - see the section below in this file

## SDK Overview

The Zoom Cobrowse SDK is a JavaScript library that provides:

- **Real-Time Co-Browsing**: Agent sees customer's browser activity live
- **PIN-Based Sessions**: Secure 6-digit PIN for customer-to-agent connection
- **Annotation Tools**: Drawing, highlighting, vanishing pen, rectangle, color picker
- **Privacy Masking**: CSS selector-based masking of sensitive form fields
- **Remote Assist**: Agent can scroll customer's page (with consent)
- **Multi-Tab Persistence**: Session continues when customer opens new tabs
- **Auto-Reconnection**: Session recovers from page refresh (2-minute window)
- **Session Events**: Real-time events for session state changes
- **HTTPS Required**: Secure connections (HTTP only works on loopback/local development hosts)
- **No Plugins**: Pure JavaScript, no browser extensions needed

## Two Roles Architecture

Cobrowse has **two distinct roles**, each with different integration patterns:

| Role | role_type | Integration | JWT Required | Purpose |
|------|-----------|-------------|--------------|---------|
| **Customer** | 1 | Website integration (CDN or npm) | Yes | User who shares their browser session |
| **Agent** | 2 | Iframe (CDN) or npm (BYOP only) | Yes | Support staff who views/assists customer |

**Key Insight**: Customer and agent use **different integration methods** but the same JWT authentication pattern.

## Read This First (Critical)

For customer/agent demos, treat the PIN delivered by the customer SDK's `pincode_updated` event as the only user-facing PIN.

- Show one clearly labeled value in the UI (for example, **Support PIN**).
- Use that same PIN when the agent joins.
- Do not show users provisional or debug PINs from backend records created before the session starts.

If these rules are ignored, the agent desk often fails with `Pincode is not found` / code `30308`.
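
One way to follow these rules is to let a single event handler own the displayed PIN. This is a minimal sketch: `session.on("pincode_updated", ...)` and `payload.pincode` come from this guide, while `bindSupportPin` and `pinLabel` are hypothetical names introduced for illustration.

```javascript
// Hypothetical helper (not an SDK API). `pinLabel` is assumed to be any
// element with a writable `textContent`, such as a <span>.
function bindSupportPin(session, pinLabel) {
  let supportPin = null; // stays null until the SDK reports a PIN

  session.on("pincode_updated", (payload) => {
    // Always overwrite, so the UI shows the most recent SDK-issued PIN.
    supportPin = payload.pincode;
    pinLabel.textContent = `Support PIN: ${supportPin}`;
  });

  // Getter for code that needs the PIN, so nothing reads a backend PIN instead.
  return () => supportPin;
}
```

Call it inside the `init` callback, for example `bindSupportPin(session, document.getElementById("support-pin"))`, where `support-pin` is an assumed element id.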

### Typical Production Flow (Most Common)

This is the flow most teams implement first, and what users usually expect in demos:

1. **Customer starts session first** (`role_type=1`)
   - Backend creates/records session
   - Backend returns customer JWT
   - Customer SDK starts and receives a PIN
2. **Agent joins second** (`role_type=2`)
   - Agent enters customer PIN
   - Backend validates PIN and session state
   - Backend returns agent JWT
   - Agent opens Zoom-hosted desk iframe (or custom npm agent UI in BYOP)

A demo with only one generic "session" user, and no separate customer and agent roles, is incomplete for real cobrowse operations.
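
The backend side of this flow can be sketched as a small session registry. Everything here except the `role_type` values and the `user_id` claim is an assumption: `createSessionRegistry`, its methods, the injected `signToken` function, and the idea that the customer page reports its SDK-issued PIN back to your server.

```javascript
// Hypothetical in-memory registry; a real deployment would likely use a shared store.
// `signToken` is an assumed function that returns a signed JWT for the given claims.
function createSessionRegistry(signToken) {
  const sessionsById = new Map();

  return {
    // Step 1: record the session and return the customer JWT.
    startCustomer(sessionId, userId) {
      sessionsById.set(sessionId, { pin: null, active: true });
      return signToken({ role_type: 1, user_id: userId });
    },

    // Assumption: the customer page forwards the PIN from `pincode_updated`.
    recordPin(sessionId, pin) {
      const record = sessionsById.get(sessionId);
      if (!record) throw new Error("Unknown session");
      record.pin = pin;
    },

    // Step 2: validate PIN and session state, then return the agent JWT.
    joinAgent(pin, userId) {
      const match = [...sessionsById.values()].find(
        (record) => record.active && record.pin !== null && record.pin === pin
      );
      if (!match) throw new Error("No active session for this PIN");
      return signToken({ role_type: 2, user_id: userId });
    },

    // Mark the session closed so its PIN is no longer accepted.
    endSession(sessionId) {
      const record = sessionsById.get(sessionId);
      if (record) record.active = false;
    }
  };
}
```

Starting each record with `pin: null` means an agent cannot join until the SDK-issued PIN has been recorded.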

## Prerequisites

### Platform Requirements

- **Supported Browsers**:
  - Chrome 80+ ✓
  - Firefox 78+ ✓
  - Safari 14+ ✓
  - Edge 80+ ✓
  - Internet Explorer ✗ (not supported)

- **Network Requirements**:
  - HTTPS required (HTTP works on loopback/local development hosts only)
  - Allow cross-origin requests to `*.zoom.us`
  - CSP headers must allow Zoom domains (see [CORS and CSP guide](troubleshooting/cors-csp.md))

- **Third-Party Cookies**:
  - Third-party cookies must be enabled for the session to reconnect after a page refresh
  - Browser privacy modes may limit certain features

### Zoom Account Requirements

1. **Zoom Workplace Account** with SDK Universal Credit
2. **Video SDK App** created in Zoom Marketplace
3. **Cobrowse SDK Credentials** from the app's Cobrowse tab

**Note**: Cobrowse SDK is a **feature of Video SDK** (not a separate product).

### Credentials Overview

You'll receive **4 credentials** from Zoom Marketplace → Video SDK App → Cobrowse tab:

| Credential | Type | Used For | Exposure Safe? |
|------------|------|----------|----------------|
| **SDK Key** | Public | CDN URL, JWT `app_key` claim | ✓ Yes (client-side) |
| **SDK Secret** | Private | Sign JWTs | ✗ No (server-side only) |
| **API Key** | Private | REST API calls (optional) | ✗ No (server-side only) |
| **API Secret** | Private | REST API calls (optional) | ✗ No (server-side only) |

**Critical**: SDK Key is **public** (embedded in CDN URL), but SDK Secret must **never** be exposed client-side.

## Quick Start

### Step 1: Get SDK Credentials

1. Go to [Zoom Marketplace](https://marketplace.zoom.us/)
2. Open your **Video SDK App** (or create one)
3. Navigate to the **Cobrowse** tab
4. Copy your credentials:
   - SDK Key
   - SDK Secret
   - API Key (optional)
   - API Secret (optional)

### Step 2: Set Up Token Server

Deploy a server-side endpoint to generate JWTs. Use the official sample:

```bash
git clone https://github.com/zoom/cobrowsesdk-auth-endpoint-sample.git
cd cobrowsesdk-auth-endpoint-sample
npm install

# Create .env file
cat > .env << EOF
ZOOM_SDK_KEY=your_sdk_key_here
ZOOM_SDK_SECRET=your_sdk_secret_here
PORT=4000
EOF

npm start
```

**Token endpoint:**
```javascript
// Request body: POST https://YOUR_TOKEN_SERVICE_BASE_URL
const requestBody = {
  role: 1,             // 1 = customer, 2 = agent
  userId: "user123",
  userName: "John Doe"
};

// Response body (token truncated)
const responseBody = {
  token: "eyJhbGciOiJIUzI1NiIs..."
};
```
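
To show roughly what the token server does, here is a minimal Node.js signing sketch. The sample token prefix decodes to an HS256 header, and `app_key` and `role_type` are named in this guide. The payload also carries the `user_id`, `user_name`, `iat`, and `exp` claims, with a two-hour lifetime. `signCobrowseToken` itself is an assumption; check the JWT Authentication guide for the required claim set.

```javascript
const { createHmac } = require("node:crypto");

// Serialize an object as a base64url JWT segment.
const encodeSegment = (value) =>
  Buffer.from(JSON.stringify(value)).toString("base64url");

// Hypothetical helper. Run it on the server only: it needs the SDK Secret.
function signCobrowseToken({ role, userId, userName }, sdkKey, sdkSecret) {
  if (role !== 1 && role !== 2) {
    throw new Error("role must be 1 (customer) or 2 (agent)");
  }

  const iat = Math.floor(Date.now() / 1000);
  const header = { alg: "HS256", typ: "JWT" };
  const payload = {
    app_key: sdkKey,     // SDK Key, not API Key
    role_type: role,
    user_id: userId,
    user_name: userName,
    iat,
    exp: iat + 7200      // 2 hours
  };

  // HS256 signs "<header>.<payload>" with HMAC-SHA256.
  const signingInput = `${encodeSegment(header)}.${encodeSegment(payload)}`;
  const signature = createHmac("sha256", sdkSecret)
    .update(signingInput)
    .digest("base64url");
  return `${signingInput}.${signature}`;
}
```

Because `role` arrives in the request body, authenticate the caller before signing a token with `role` 2.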

### Step 3: Customer Side Integration (CDN)

```html
<!DOCTYPE html>
<html>
<head>
  <title>Customer - Cobrowse Demo</title>
  <script type="module">
    const ZOOM_SDK_KEY = 'YOUR_SDK_KEY';
    
    // Load SDK from CDN
    (function(r, a, b, f, c, d) {
      r[f] = r[f] || { init: function() { r.ZoomCobrowseSDKInitArgs = arguments }};
      var fragment = a.createDocumentFragment();
      function loadJs(url) {
        c = a.createElement(b);
        d = a.getElementsByTagName(b)[0];
        c["async"] = false;
        c.src = url;
        fragment.appendChild(c);
      }
      loadJs(`https://us01-zcb.zoom.us/static/resource/sdk/${ZOOM_SDK_KEY}/js/2.13.2`);
      d.parentNode.insertBefore(fragment, d);
    })(window, document, "script", "ZoomCobrowseSDK");
  </script>
</head>
<body>
  <h1>Customer Support</h1>
  <button id="cobrowse-btn" disabled>Loading...</button>
  
  <!-- Sensitive fields - will be masked from agent -->
  <label>SSN: <input type="text" class="pii-mask" placeholder="XXX-XX-XXXX"></label>
  <label>Credit Card: <input type="text" class="pii-mask" placeholder="XXXX-XXXX-XXXX-XXXX"></label>
  
  <script type="module">
    let sessionRef = null;
    
    const settings = {
      allowAgentAnnotation: true,
      allowCustomerAnnotation: true,
      piiMask: {
        maskCssSelectors: ".pii-mask",
        maskType: "custom_input"
      }
    };
    
    ZoomCobrowseSDK.init(settings, function({ success, session, error }) {
      if (success) {
        sessionRef = session;
        
        // Listen for PIN code
        session.on("pincode_updated", (payload) => {
          console.log("PIN Code:", payload.pincode);
          // IMPORTANT: this is the PIN the agent must use to join
          alert(`Share this PIN with agent: ${payload.pincode}`);
        });
        
        // Listen for session events
        session.on("session_started", () => console.log("Session started"));
        session.on("agent_joined", () => console.log("Agent joined"));
        session.on("agent_left", () => console.log("Agent left"));
        session.on("session_ended", () => console.log("Session ended"));
        
        document.getElementById("cobrowse-btn").disabled = false;
        document.getElementById("cobrowse-btn").innerText = "Start Cobrowse Session";
      } else {
        console.error("SDK init failed:", error);
      }
    });
    
    document.getElementById("cobrowse-btn").addEventListener("click", async () => {
      // Fetch JWT from your server
      const response = await fetch("https://YOUR_TOKEN_SERVICE_BASE_URL", {
        method: "POST",
        headers: { "Content-Type": "application/json" },
        body: JSON.stringify({
          role: 1,
          userId: "customer_" + Date.now(),
          userName: "Customer"
        })
      });
      if (!response.ok) {
        console.error("Token request failed:", response.status);
        return;
      }
      const { token } = await response.json();
      
      // Start cobrowse session
      sessionRef.start({ sdkToken: token });
    });
  </script>
</body>
</html>
```

### Step 4: Agent Side Integration (Iframe)

```html
<!DOCTYPE html>
<html>
<head>
  <title>Agent Portal</title>
</head>
<body>
  <h1>Agent Portal</h1>
  <iframe 
    id="agent-iframe"
    width="1024" 
    height="768"
    allow="autoplay *; camera *; microphone *; display-capture *; geolocation *;"
  ></iframe>
  
  <script>
    async function connectAgent() {
      // Fetch JWT from your server
      const response = await fetch("https://YOUR_TOKEN_SERVICE_BASE_URL", {
        method: "POST",
        headers: { "Content-Type": "application/json" },
        body: JSON.stringify({
          role: 2,
          userId: "agent_" + Date.now(),
          userName: "Support Agent"
        })
      });
      if (!response.ok) {
        console.error("Token request failed:", response.status);
        return;
      }
      const { token } = await response.json();
      
      // Load Zoom agent portal
      const iframe = document.getElementById("agent-iframe");
      iframe.src = `https://us01-zcb.zoom.us/sdkapi/zcb/frame-templates/desk?access_token=${token}`;
    }
    
    connectAgent();
  </script>
</body>
</html>
```

### Step 5: Test the Integration

1. Open **two separate browsers** (or incognito + normal)
2. **Customer browser**: Open customer page, click "Start Cobrowse Session"
3. **Customer browser**: Note the 6-digit PIN displayed
4. **Agent browser**: Open agent page, enter the PIN code
5. **Both browsers**: Session connects, agent can see customer's page
6. **Test features**: Annotations, data masking, remote assist

## Key Features

### 1. Annotation Tools

Both customer and agent can draw on the shared screen:

```javascript
const settings = {
  allowAgentAnnotation: true,      // Agent can draw
  allowCustomerAnnotation: true    // Customer can draw
};
```

**Available tools**:
- Pen (persistent)
- Vanishing pen (disappears after 4 seconds)
- Rectangle
- Color picker
- Eraser
- Undo/Redo

### 2. Privacy Masking

Hide sensitive fields from agents using CSS selectors:

```javascript
const settings = {
  piiMask: {
    maskType: "custom_input",           // Mask specific fields
    maskCssSelectors: ".pii-mask, #ssn", // CSS selectors
    maskHTMLAttributes: "data-sensitive=true" // HTML attributes
  }
};
```

**Supported masking**:
- Text nodes ✓
- Form inputs ✓
- Select elements ✓
- Images ✗ (not supported)
- Links ✗ (not supported)
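
Since images and links cannot be masked, a development-time check can flag selectors that match them. This sketch uses only standard DOM calls; `findUnmaskableMatches` is a hypothetical helper, not part of the SDK.

```javascript
// Tags this guide lists as unsupported for masking.
const UNMASKABLE_TAGS = new Set(["IMG", "A"]);

// Hypothetical helper: returns matched elements that masking would not cover.
// It checks the matched elements themselves, not their descendants.
function findUnmaskableMatches(root, maskCssSelectors) {
  return Array.from(root.querySelectorAll(maskCssSelectors)).filter((element) =>
    UNMASKABLE_TAGS.has(element.tagName.toUpperCase())
  );
}
```

For example, `findUnmaskableMatches(document, ".pii-mask, #ssn")` lists elements whose sensitive content you may need to hide or restructure another way.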

### 3. Remote Assist

The agent can scroll the customer's page:

```javascript
const settings = {
  remoteAssist: {
    enable: true,
    enableCustomerConsent: true,        // Customer must approve
    remoteAssistTypes: ['scroll_page'], // Only scroll supported
    requireStopConfirmation: false      // No confirmation required when stopping
  }
};
```

### 4. Multi-Tab Session Persistence

The session continues when the customer opens new tabs:

```javascript
const settings = {
  multiTabSessionPersistence: {
    enable: true,
    stateCookieKey: '$$ZCB_SESSION$$'  // Cookie key (base64 encoded)
  }
};
```
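
Each feature snippet declares its own `settings`, but `ZoomCobrowseSDK.init` takes a single object. A minimal sketch of combining them, assuming the features can be enabled together; the keys come from this guide, and the grouping variables are hypothetical.

```javascript
// Hypothetical grouping variables, one per feature.
const annotationSettings = {
  allowAgentAnnotation: true,
  allowCustomerAnnotation: true
};
const maskingSettings = {
  piiMask: { maskType: "custom_input", maskCssSelectors: ".pii-mask, #ssn" }
};
const remoteAssistSettings = {
  remoteAssist: {
    enable: true,
    enableCustomerConsent: true,
    remoteAssistTypes: ["scroll_page"],
    requireStopConfirmation: false
  }
};
const multiTabSettings = {
  multiTabSessionPersistence: { enable: true, stateCookieKey: "$$ZCB_SESSION$$" }
};

// The groups use different top-level keys, so a shallow spread loses nothing.
const settings = {
  ...annotationSettings,
  ...maskingSettings,
  ...remoteAssistSettings,
  ...multiTabSettings
};
```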

## Session Lifecycle

### Customer Flow

1. **Load SDK** → CDN script loads `ZoomCobrowseSDK`
2. **Initialize** → `ZoomCobrowseSDK.init(settings, callback)`
3. **Fetch JWT** → Request token from your server (role_type=1)
4. **Start Session** → `session.start({ sdkToken })`
5. **PIN Generated** → `pincode_updated` event fires
6. **Share PIN** → Customer gives 6-digit PIN to agent
7. **Agent Joins** → `agent_joined` event fires
8. **Session Active** → Real-time synchronization begins
9. **End Session** → `session.end()` or agent leaves
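
The event-driven steps of this flow can drive a simple status indicator. The event names come from this guide; the status labels, `trackCustomerStatus`, and the `onStatus` callback are assumptions for illustration.

```javascript
// Hypothetical mapping from SDK events to app-level status labels.
const STATUS_BY_EVENT = {
  pincode_updated: "waiting_for_agent",
  agent_joined: "active",
  session_reconnecting: "reconnecting",
  session_ended: "ended"
};

// Hypothetical helper: subscribes to each event and reports the mapped status.
function trackCustomerStatus(session, onStatus) {
  for (const [eventName, status] of Object.entries(STATUS_BY_EVENT)) {
    session.on(eventName, () => onStatus(status));
  }
}
```

The sketch treats `session_ended` as the end signal rather than `agent_left`, because a session can have more than one agent.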

### Agent Flow

1. **Fetch JWT** → Request token from your server (role_type=2)
2. **Load Iframe** → Point to Zoom agent portal with token
3. **Enter PIN** → Agent inputs customer's 6-digit PIN
4. **Connect** → `session_joined` event fires
5. **View Session** → Agent sees customer's browser
6. **Use Tools** → Annotations, remote assist, zoom
7. **Leave Session** → Click "Leave Cobrowse" button

### Session Recovery (Auto-Reconnect)

When the customer refreshes the page, check whether the previous session can be rejoined:

```javascript
ZoomCobrowseSDK.init(settings, function({ success, session, error }) {
  if (success) {
    const sessionInfo = session.getSessionInfo();
    
    // Check if session is recoverable
    if (sessionInfo.sessionStatus === 'session_recoverable') {
      session.join();  // Auto-rejoin previous session
    } else {
      // Start new session
      session.start({ sdkToken });
    }
  }
});
```

**Recovery window**: 2 minutes. If the customer has not reconnected by then, the session ends.

## Critical Gotchas and Best Practices

### ⚠️ CRITICAL: SDK Secret Must Stay Server-Side

**Problem**: Developers often embed the SDK Secret in frontend code by accident.

**Solution**:
- ✓ **SDK Key** → Safe to expose (embedded in CDN URL)
- ✗ **SDK Secret** → Never expose (use for JWT signing server-side)

```javascript
// ❌ WRONG - Secret exposed in frontend (signJWT is a placeholder for any signing call)
const jwt = signJWT(payload, 'YOUR_SDK_SECRET');  // Security risk!

// ✅ CORRECT - Secret stays on server; the browser only requests a signed token
const response = await fetch('/api/token', {
  method: 'POST',
  headers: { 'Content-Type': 'application/json' },
  body: JSON.stringify({ role: 1, userId, userName })
});
const { token } = await response.json();
```

### SDK Key vs API Key (Different Purposes!)

| Credential | Used For | JWT Claim |
|------------|----------|-----------|
| **SDK Key** | CDN URL, JWT `app_key` | `app_key: "SDK_KEY"` |
| **API Key** | REST API calls (optional) | Not used in JWT |

**Common mistake**: Using the API Key instead of the SDK Key in the JWT `app_key` claim.
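
A quick way to catch this mistake is to decode the token payload and compare `app_key` with your SDK Key. This Node.js sketch is for debugging only, and `tokenUsesSdkKey` is a hypothetical helper.

```javascript
// Hypothetical debugging helper. It decodes the payload but does NOT verify the signature.
function tokenUsesSdkKey(token, sdkKey) {
  const segments = token.split(".");
  if (segments.length !== 3) {
    throw new Error("Expected a JWT with three segments");
  }

  // The middle segment is base64url-encoded JSON holding the claims.
  const claims = JSON.parse(Buffer.from(segments[1], "base64url").toString("utf8"));
  return claims.app_key === sdkKey;
}
```

For example, `tokenUsesSdkKey(token, process.env.ZOOM_SDK_KEY)` should be `true` for tokens your server issues.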

### Session Limits

| Limit | Value | What Happens |
|-------|-------|--------------|
| Customers per session | 1 | Error 1012: `SESSION_CUSTOMER_COUNT_LIMIT` |
| Agents per session | 5 | Error 1013: `SESSION_AGENT_COUNT_LIMIT` |
| Active sessions per browser | 1 | Error 1004: `SESSION_COUNT_LIMIT` |
| PIN code length | 10 chars max | Error 1008: `SESSION_PIN_INVALID_FORMAT` |
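
These limit errors can be turned into messages a user can act on. The codes and limits come from the table; the message wording and `describeLimitError` are assumptions, and how you read the numeric code from the SDK's error object depends on the API Reference.

```javascript
// Codes from the limits table; message text is illustrative.
const LIMIT_MESSAGES = new Map([
  [1004, "This browser already has an active session."],
  [1008, "The PIN format is invalid (10 characters maximum)."],
  [1012, "This session already has a customer."],
  [1013, "This session already has the maximum of 5 agents."]
]);

// Hypothetical helper: accepts a numeric or numeric-string code.
function describeLimitError(code) {
  return LIMIT_MESSAGES.get(Number(code)) ?? `Cobrowse error ${code}.`;
}
```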

### Session Timeout Behavior

| Event | Timeout | What Happens |
|-------|---------|--------------|
| Agent waiting for customer | 3 minutes | Session ends automatically |
| Page refresh reconnection | 2 minutes | Session ends if not reconnected |
| Reconnection attempts | 2 attempts max | Session ends after 2 failed attempts |
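
If you want to show a countdown for these timeouts, a small calculation is enough. The durations come from the table; `secondsRemaining` and its arguments are hypothetical, and the result is only a client-side estimate, so rely on SDK events for the actual session state.

```javascript
// Durations from the timeout table, in milliseconds. Key names are hypothetical.
const TIMEOUTS_MS = {
  agentWaiting: 3 * 60 * 1000,
  refreshReconnect: 2 * 60 * 1000
};

// Hypothetical helper: whole seconds left (rounded up), never below zero.
function secondsRemaining(kind, startedAtMs, nowMs = Date.now()) {
  const leftMs = startedAtMs + TIMEOUTS_MS[kind] - nowMs;
  return Math.max(0, Math.ceil(leftMs / 1000));
}
```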

### HTTPS Requirement

**Problem**: SDK doesn't load on HTTP sites.

**Solution**:
- Production: Use HTTPS ✓
- Development: Use a loopback host for local HTTP testing ✓
- Development: Use a local HTTPS endpoint with a trusted/self-signed cert if required ✓
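
A preflight check can report this problem before the SDK fails to load. This sketch assumes "loopback" means `localhost`, `127.x.x.x`, or `[::1]`; the SDK may accept a different set, and `isAllowedPageUrl` is a hypothetical helper.

```javascript
// Hypothetical preflight helper based on the HTTPS rule in this guide.
function isAllowedPageUrl(pageUrl) {
  const { protocol, hostname } = new URL(pageUrl);
  if (protocol === "https:") return true;
  if (protocol !== "http:") return false;

  // Assumed loopback hosts. URL keeps the brackets on IPv6 hostnames.
  return (
    hostname === "localhost" ||
    hostname === "[::1]" ||
    /^127(\.\d{1,3}){3}$/.test(hostname)
  );
}
```

In the browser, call `isAllowedPageUrl(window.location.href)` before loading the SDK and show a warning when it returns `false`.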

### Third-Party Cookies Required

**Problem**: Refresh reconnection doesn't work.

**Solution**: Enable third-party cookies in browser settings.

**Affected scenarios**:
- Browser privacy mode
- Safari with "Prevent cross-site tracking" enabled
- Chrome with "Block third-party cookies" enabled

### Distribution Method Confusion

| Method | Use Case | Agent Integration | BYOP Required |
|--------|----------|-------------------|---------------|
| **CDN** | Most use cases | Zoom-hosted iframe | No (auto PIN) |
| **npm** | Custom agent UI, full control | Custom npm integration | Yes (required) |

**Key Insight**: If you want **npm** integration, you **must** use BYOP (Bring Your Own PIN) mode.
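
In BYOP mode your own code supplies the PIN. A minimal Node.js sketch of generating one within the 10-character limit, assuming a numeric PIN is acceptable; `generatePin` is hypothetical, and passing the PIN to the SDK is covered in the BYOP guide.

```javascript
const { randomInt } = require("node:crypto");

const MAX_PIN_LENGTH = 10; // limit behind error 1008

// Hypothetical helper: builds a numeric PIN (assumed format) one digit at a time,
// which keeps leading zeros and uses a cryptographically secure source.
function generatePin(length = 6) {
  if (!Number.isInteger(length) || length < 1 || length > MAX_PIN_LENGTH) {
    throw new RangeError(`PIN length must be between 1 and ${MAX_PIN_LENGTH}`);
  }
  return Array.from({ length }, () => randomInt(0, 10)).join("");
}
```

A random PIN can still collide with one in use, so be ready to generate a new one on error 1010 (`SESSION_START_PIN_CONFLICT`).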

### Cross-Origin Iframe Handling

**Problem**: Cobrowse doesn't work in cross-origin iframes.

**Solution**: Add the SDK loader snippet to the page loaded inside each cross-origin iframe:

```html
<script>
const ZOOM_SDK_KEY = "YOUR_SDK_KEY_HERE";

(function(r,a,b,f,c,d){r[f]=r[f]||{init:function(){r.ZoomCobrowseSDKInitArgs=arguments}};
var fragment=a.createDocumentFragment();function loadJs(url) {c=a.createElement(b);d=a.getElementsByTagName(b)[0];c.async=false;c.src=url;fragment.appendChild(c);};
loadJs(`https://us01-zcb.zoom.us/static/resource/sdk/${ZOOM_SDK_KEY}/js`);d.parentNode.insertBefore(fragment,d);})(window,document,'script','ZoomCobrowseSDK');
</script>
```

**Same-origin iframes**: No extra setup needed.
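
To find which iframes need the snippet, compare each frame's origin with the page's origin. This sketch looks only at the `src` URL, so it does not account for redirects or sandboxed frames; `isCrossOriginFrame` is a hypothetical helper.

```javascript
// Hypothetical helper: true when the iframe src has a different origin than the page.
function isCrossOriginFrame(iframeSrc, pageUrl) {
  // Resolve relative src values against the page URL.
  const frameUrl = new URL(iframeSrc, pageUrl);

  // about:blank frames inherit the parent's origin, so treat them as same-origin.
  if (frameUrl.protocol === "about:") return false;

  // Origin is scheme + host + port.
  return frameUrl.origin !== new URL(pageUrl).origin;
}
```

In the browser, try `[...document.querySelectorAll("iframe")].filter((f) => isCrossOriginFrame(f.src, location.href))`.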

## Known Limitations

### Synchronization Limits

**Not synchronized**:
- HTML5 Canvas elements
- WebGL content
- Audio and Video elements
- Shadow DOM
- PDF rendered with Canvas
- Web Components

**Partially synchronized**:
- Drop-down boxes (only selected result)
- Date pickers (only selected result)
- Color pickers (only selected result)
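
Before rolling out Cobrowse on a page, a rough audit can list content the agent is unlikely to see. This sketch uses standard DOM properties; `findUnsyncedElements` is hypothetical, and treating hyphenated tag names as Web Components is a heuristic.

```javascript
// Canvas also covers WebGL content and PDFs rendered with Canvas.
const UNSYNCED_TAGS = new Set(["CANVAS", "AUDIO", "VIDEO"]);

// Hypothetical audit helper for the "Not synchronized" list.
function findUnsyncedElements(root) {
  return Array.from(root.querySelectorAll("*")).filter((element) => {
    const tag = element.tagName.toUpperCase();
    return (
      UNSYNCED_TAGS.has(tag) ||
      tag.includes("-") ||          // heuristic: custom element names contain a hyphen
      Boolean(element.shadowRoot)   // detects open shadow roots only
    );
  });
}
```

Run `findUnsyncedElements(document)` in the browser console on the pages customers will share.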

### Rendering Limits

- High-resolution images may be compressed
- Different screen sizes may cause CSS media query differences
- Cross-origin images may not render (CORS restrictions)
- Cross-origin fonts may not render (CORS restrictions)

### Masking Limits

**Supported**:
- Text nodes ✓
- Form inputs ✓
- Select elements ✓

**Not supported**:
- `<img>` elements ✗
- Links ✗

## Complete Documentation Library

This skill includes comprehensive guides organized by category:

### Core Concepts
- **[Two Roles Pattern](concepts/two-roles-pattern.md)** - Customer vs Agent architecture
- **[Session Lifecycle](concepts/session-lifecycle.md)** - Complete flow from start to end
- **[JWT Authentication](concepts/jwt-authentication.md)** - Token structure and signing
- **[Distribution Methods](concepts/distribution-methods.md)** - CDN vs npm (BYOP)

### Examples
- **[Customer Integration](examples/customer-integration.md)** - Complete customer-side setup
- **[Agent Integration](examples/agent-integration.md)** - Iframe and npm agent setups
- **[Annotations](examples/annotations.md)** - Drawing tools configuration
- **[Privacy Masking](examples/privacy-masking.md)** - Field masking patterns
- **[Remote Assist](examples/remote-assist.md)** - Agent page control
- **[Multi-Tab Persistence](examples/multi-tab-persistence.md)** - Cross-tab sessions
- **[BYOP Custom PIN](examples/byop-custom-pin.md)** - Custom PIN codes

### References
- **[API Reference](references/api-reference.md)** - Complete SDK methods and events
- **[Settings Reference](references/settings-reference.md)** - All initialization settings
- **[Error Codes](references/error-codes.md)** - Complete error reference
- **[Session Events](references/session-events.md)** - All event types

### Troubleshooting
- **[Common Issues](troubleshooting/common-issues.md)** - Quick diagnostics
- **[Error Codes](troubleshooting/error-codes.md)** - Error code reference
- **[CORS and CSP](troubleshooting/cors-csp.md)** - Cross-origin configuration
- **[Browser Compatibility](troubleshooting/browser-compatibility.md)** - Browser support

## Resources

- **Official Docs**: https://developers.zoom.us/docs/cobrowse-sdk/
- **API Reference**: https://marketplacefront.zoom.us/sdk/cobrowse/
- **Quickstart Repo**: https://github.com/zoom/CobrowseSDK-Quickstart
- **Auth Endpoint Sample**: https://github.com/zoom/cobrowsesdk-auth-endpoint-sample
- **Dev Forum**: https://devforum.zoom.us/
- **Developer Blog**: https://developers.zoom.us/blog/?category=zoom-cobrowse-sdk

---

**Need help?** Start with the Integrated Index section below for complete navigation.

---

## Integrated Index

_This section was migrated from `SKILL.md`._

**Complete navigation guide for all Cobrowse SDK documentation.**

## Getting Started (Start Here!)

If you're new to Zoom Cobrowse SDK, follow this learning path:

1. **[SKILL.md](SKILL.md)** - Main overview and quick start
2. **[5-Minute Runbook](RUNBOOK.md)** - Preflight checks for common failures
3. **[Get Started Guide](get-started.md)** - Step-by-step setup from credentials to first session
4. **[Session Lifecycle](concepts/session-lifecycle.md)** - Understand the complete customer and agent flow
5. **[Customer Integration](examples/customer-integration.md)** - Integrate SDK into your website
6. **[Agent Integration](examples/agent-integration.md)** - Set up agent portal

## Core Concepts

Foundational concepts you need to understand:

- **[Two Roles Pattern](concepts/two-roles-pattern.md)** - Customer (role_type=1) vs Agent (role_type=2) architecture
- **[Session Lifecycle](concepts/session-lifecycle.md)** - Complete flow: init → start → PIN → connect → end
- **[JWT Authentication](concepts/jwt-authentication.md)** - Token structure, signing, SDK Key vs API Key
- **[Distribution Methods](concepts/distribution-methods.md)** - CDN vs npm (BYOP mode)

## Examples and Patterns

Complete working examples for common scenarios:

### Session Management
- **[Customer Integration](examples/customer-integration.md)** - Complete customer-side implementation (CDN and npm)
- **[Agent Integration](examples/agent-integration.md)** - Iframe and npm agent setup patterns
- **[Session Events](examples/session-events.md)** - Handle all session lifecycle events
- **[Auto-Reconnection](examples/auto-reconnection.md)** - Page refresh and session recovery

### Features
- **[Annotation Tools](examples/annotations.md)** - Enable drawing, highlighting, vanishing pen
- **[Privacy Masking](examples/privacy-masking.md)** - Mask sensitive fields with CSS selectors
- **[Remote Assist](examples/remote-assist.md)** - Agent can scroll customer's page
- **[Multi-Tab Persistence](examples/multi-tab-persistence.md)** - Session continues across browser tabs
- **[BYOP Custom PIN](examples/byop-custom-pin.md)** - Bring Your Own PIN with npm integration

## References

Complete API and configuration references:

### SDK Reference
- **[API Reference](references/api-reference.md)** - All SDK methods and interfaces
  - ZoomCobrowseSDK.init()
  - session.start()
  - session.join()
  - session.end()
  - session.on()
  - session.getSessionInfo()
  
- **[Settings Reference](references/settings-reference.md)** - All initialization settings
  - allowAgentAnnotation
  - allowCustomerAnnotation
  - piiMask
  - remoteAssist
  - multiTabSessionPersistence

- **[Session Events Reference](references/session-events.md)** - All event types
  - pincode_updated
  - session_started
  - session_ended
  - agent_joined
  - agent_left
  - session_error
  - session_reconnecting
  - remote_assist_started
  - remote_assist_stopped

### Error Reference
- **[Error Codes](references/error-codes.md)** - Complete error code reference
  - 1001-1017: Session errors
  - 2001: Token errors
  - 9999: Service errors

### Official Documentation
- **[Get Started](references/get-started.md)** - Official get started documentation (crawled)
- **[Features](references/features.md)** - Official features documentation (crawled)
- **[Authorization](references/authorization.md)** - Official JWT authorization docs (crawled)
- **[API Documentation](references/api.md)** - Crawled API reference docs

## Troubleshooting

Quick diagnostics and common issue resolution:

- **[Common Issues](troubleshooting/common-issues.md)** - Quick fixes for frequent problems
  - SDK not loading
  - Token generation fails
  - Agent can't connect
  - Fields not masked
  - Session doesn't reconnect after refresh

- **[Error Codes](troubleshooting/error-codes.md)** - Error code lookup and solutions
  - Session start/join failures (1001, 1011, 1016)
  - Session limit errors (1002, 1004, 1012, 1013, 1015)
  - PIN code errors (1006, 1008, 1009, 1010)
  - Token errors (2001)

- **[CORS and CSP](troubleshooting/cors-csp.md)** - Cross-origin and Content Security Policy setup
  - Access-Control-Allow-Origin headers
  - Content-Security-Policy headers
  - Cross-origin iframe handling
  - Same-origin iframe handling

- **[Browser Compatibility](troubleshooting/browser-compatibility.md)** - Browser requirements and limitations
  - Supported browsers (Chrome 80+, Firefox 78+, Safari 14+, Edge 80+)
  - Internet Explorer not supported
  - Privacy mode limitations
  - Third-party cookie requirements

## By Use Case

Find documentation by what you're trying to do:

### I want to...

**Set up cobrowse for the first time:**
- [Get Started Guide](get-started.md)
- [JWT Authentication](concepts/jwt-authentication.md)
- [Customer Integration](examples/customer-integration.md)
- [Agent Integration](examples/agent-integration.md)

**Add annotation tools:**
- [Annotation Tools Example](examples/annotations.md)
- [Settings Reference - allowAgentAnnotation](references/settings-reference.md#allowagentannotation)
- [Settings Reference - allowCustomerAnnotation](references/settings-reference.md#allowcustomerannotation)

**Hide sensitive data from agents:**
- [Privacy Masking Example](examples/privacy-masking.md)
- [Settings Reference - piiMask](references/settings-reference.md#piimask)

**Let agents control customer's page:**
- [Remote Assist Example](examples/remote-assist.md)
- [Settings Reference - remoteAssist](references/settings-reference.md#remoteassist)

**Use custom PIN codes:**
- [BYOP Custom PIN Example](examples/byop-custom-pin.md)
- [JWT Authentication - enable_byop](concepts/jwt-authentication.md#enable-byop)

**Handle page refreshes:**
- [Auto-Reconnection Example](examples/auto-reconnection.md)
- [Session Lifecycle - Recovery](concepts/session-lifecycle.md#session-recovery)

**Integrate with npm (not CDN):**
- [BYOP Custom PIN Example](examples/byop-custom-pin.md)
- [Distribution Methods](concepts/distribution-methods.md#npm-integration)

**Debug session connection issues:**
- [Common Issues](troubleshooting/common-issues.md)
- [Error Codes](troubleshooting/error-codes.md)
- [Session Events - session_error](examples/session-events.md#session-error)

**Configure CORS and CSP headers:**
- [CORS and CSP Guide](troubleshooting/cors-csp.md)
- [Browser Compatibility](troubleshooting/browser-compatibility.md)

## By Error Code

Quick lookup for error code solutions:

### Session Errors
- **1001** (SESSION_START_FAILED) → [Error Codes](troubleshooting/error-codes.md#1001-session-start-failed)
- **1002** (SESSION_CONNECTING_IN_PROGRESS) → [Error Codes](troubleshooting/error-codes.md#1002-session-connecting-in-progress)
- **1004** (SESSION_COUNT_LIMIT) → [Error Codes](troubleshooting/error-codes.md#1004-session-count-limit)
- **1011** (SESSION_JOIN_FAILED) → [Error Codes](troubleshooting/error-codes.md#1011-session-join-failed)
- **1012** (SESSION_CUSTOMER_COUNT_LIMIT) → [Error Codes](troubleshooting/error-codes.md#1012-session-customer-count-limit)
- **1013** (SESSION_AGENT_COUNT_LIMIT) → [Error Codes](troubleshooting/error-codes.md#1013-session-agent-count-limit)
- **1015** (SESSION_DUPLICATE_USER) → [Error Codes](troubleshooting/error-codes.md#1015-session-duplicate-user)
- **1016** (NETWORK_ERROR) → [Error Codes](troubleshooting/error-codes.md#1016-network-error)
- **1017** (SESSION_CANCELING_IN_PROGRESS) → [Error Codes](troubleshooting/error-codes.md#1017-session-canceling-in-progress)

### PIN Errors
- **1006** (SESSION_JOIN_PIN_NOT_FOUND) → [Error Codes](troubleshooting/error-codes.md#1006-session-join-pin-not-found)
- **1008** (SESSION_PIN_INVALID_FORMAT) → [Error Codes](troubleshooting/error-codes.md#1008-session-pin-invalid-format)
- **1009** (SESSION_START_PIN_REQUIRED) → [Error Codes](troubleshooting/error-codes.md#1009-session-start-pin-required)
- **1010** (SESSION_START_PIN_CONFLICT) → [Error Codes](troubleshooting/error-codes.md#1010-session-start-pin-conflict)

### Auth Errors
- **2001** (TOKEN_INVALID) → [Error Codes](troubleshooting/error-codes.md#2001-token-invalid)

### Service Errors
- **9999** (UNDEFINED) → [Error Codes](troubleshooting/error-codes.md#9999-undefined)

## Documentation Structure

```
cobrowse-sdk/
├── SKILL.md                    # This file - main entry point and navigation
├── RUNBOOK.md                  # 5-minute preflight checks
├── get-started.md              # Step-by-step setup guide
│
├── concepts/                   # Core concepts
│   ├── two-roles-pattern.md
│   ├── session-lifecycle.md
│   ├── jwt-authentication.md
│   └── distribution-methods.md
│
├── examples/                   # Working examples
│   ├── customer-integration.md
│   ├── agent-integration.md
│   ├── annotations.md
│   ├── privacy-masking.md
│   ├── remote-assist.md
│   ├── multi-tab-persistence.md
│   ├── byop-custom-pin.md
│   ├── session-events.md
│   └── auto-reconnection.md
│
├── references/                 # API and config references
│   ├── api-reference.md        # SDK methods
│   ├── settings-reference.md   # Init settings
│   ├── session-events.md       # Event types
│   ├── error-codes.md          # Error reference
│   ├── environment-variables.md # Standardized .env keys
│   ├── get-started.md          # Official docs (crawled)
│   ├── features.md             # Official docs (crawled)
│   ├── authorization.md        # Official docs (crawled)
│   └── api.md                  # API docs (crawled)
│
└── troubleshooting/            # Problem resolution
    ├── common-issues.md
    ├── error-codes.md
    ├── cors-csp.md
    └── browser-compatibility.md
```

## Search Tips

**Find by keyword:**
- "annotation" → [Annotation Tools](examples/annotations.md)
- "mask" or "privacy" → [Privacy Masking](examples/privacy-masking.md)
- "PIN" or "custom PIN" → [BYOP Custom PIN](examples/byop-custom-pin.md)
- "JWT" or "token" → [JWT Authentication](concepts/jwt-authentication.md)
- "error" → [Error Codes](troubleshooting/error-codes.md)
- "CORS" or "CSP" → [CORS and CSP](troubleshooting/cors-csp.md)
- "iframe" → [Agent Integration](examples/agent-integration.md)
- "npm" → [Distribution Methods](concepts/distribution-methods.md), [BYOP](examples/byop-custom-pin.md)
- "refresh" or "reconnect" → [Auto-Reconnection](examples/auto-reconnection.md)
- "agent" → [Agent Integration](examples/agent-integration.md), [Two Roles Pattern](concepts/two-roles-pattern.md)
- "customer" → [Customer Integration](examples/customer-integration.md), [Two Roles Pattern](concepts/two-roles-pattern.md)

---

**Not finding what you need?** Check the [Official Documentation](https://developers.zoom.us/docs/cobrowse-sdk/) or ask on the [Dev Forum](https://devforum.zoom.us/).

## Environment Variables

- See [references/environment-variables.md](references/environment-variables.md) for standardized `.env` keys and where to find each value.
