# Distribution Methods

Zoom Cobrowse supports both CDN-based and npm-based integrations. Which one fits depends on your architecture.

Choose a distribution method based on:

- how much UI control you need,
- whether you host your own agent experience,
- your deployment and Content Security Policy (CSP) constraints.
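
One way to weigh these criteria is the minimal sketch below. It is a rule of thumb, not official Zoom guidance: it picks npm when you need custom UI, host your own agent experience, or cannot allow a third-party script origin. `Requirements`, `chooseDistribution`, and the `CDN_ORIGIN` URL are hypothetical, and none of them are part of the SDK.

```typescript
type Distribution = "cdn" | "npm";

// Hypothetical shape: one field per criterion.
interface Requirements {
  needsCustomUi: boolean; // you need fine-grained UI control
  hostsOwnAgent: boolean; // you host your own agent experience
  scriptSrc: string[]; // sources listed in your CSP `script-src` directive
}

// Hypothetical placeholder: replace with the origin the SDK is really served from.
const CDN_ORIGIN = "https://cdn.example.com";

function chooseDistribution(req: Requirements): Distribution {
  // Exact match only: wildcard and scheme sources (e.g. `https:`) are not handled.
  const cdnAllowed = req.scriptSrc.some((src) => src === CDN_ORIGIN);

  // A CDN script tag is blocked if the CSP does not allow its origin.
  if (!cdnAllowed) return "npm";

  if (req.needsCustomUi || req.hostsOwnAgent) return "npm";

  return "cdn";
}

// Usage: default UI, no self-hosted agent, CDN origin allowed by the CSP.
console.log(
  chooseDistribution({
    needsCustomUi: false,
    hostsOwnAgent: false,
    scriptSrc: ["'self'", CDN_ORIGIN],
  }),
); // prints "cdn"
```

The CSP check comes first because it is a hard constraint enforced by the browser. Bundling via npm may still leave other directives, such as `connect-src` or `frame-src`, to update for any origins the SDK contacts at runtime.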

See:

- [Get Started](../get-started.md)
- [Features (official)](../references/features-official.md)
