# JWT Authentication

Generate Cobrowse JSON Web Tokens (JWTs) server-side using your SDK key and SDK secret.

Guidelines:

- Never expose the SDK secret client-side; anyone who holds it can sign valid tokens.
- Issue short-lived tokens to limit how long a leaked token can be used.
- Generate separate tokens for the customer and agent roles.
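
The guidelines above can be sketched as a minimal server-side token issuer using only the Python standard library. The HS256 algorithm, the claim names (`app_key`, `role_type`, `user_id`, `user_name`), the role values, and the 1-hour lifetime follow the Get Started reference. The environment variable names are placeholders, and the helper functions are hypothetical. Check the official Authorization reference for the required claims and allowed lifetime.

```python
import base64
import hashlib
import hmac
import json
import os
import time
from typing import Optional

# Numeric role values: 1 = customer, 2 = agent.
ROLE_TYPES = {"customer": 1, "agent": 2}
# 1 hour.
TOKEN_TTL_SECONDS = 60 * 60


def _b64url(data: bytes) -> str:
    """Base64url-encode without padding, as JWT segments require."""
    return base64.urlsafe_b64encode(data).rstrip(b"=").decode("ascii")


def _encode_segment(obj: dict) -> str:
    """Serialize a dict as compact JSON, then base64url-encode it."""
    return _b64url(json.dumps(obj, separators=(",", ":")).encode("utf-8"))


def create_cobrowse_jwt(
    sdk_key: str,
    sdk_secret: str,
    role: str,
    user_id: str,
    user_name: str,
    now: Optional[int] = None,
) -> str:
    """Hypothetical helper: sign a short-lived token for a single role."""
    if role not in ROLE_TYPES:
        raise ValueError(f"unknown role: {role!r}")
    issued_at = int(time.time()) if now is None else now
    header = {"alg": "HS256", "typ": "JWT"}  # HS256 signing.
    payload = {
        "app_key": sdk_key,
        "role_type": ROLE_TYPES[role],
        "user_id": user_id,
        "user_name": user_name,
        "iat": issued_at,
        "exp": issued_at + TOKEN_TTL_SECONDS,
    }
    signing_input = f"{_encode_segment(header)}.{_encode_segment(payload)}"
    # The secret is used only as the HMAC key; it never enters the token.
    signature = hmac.new(
        sdk_secret.encode("utf-8"), signing_input.encode("ascii"), hashlib.sha256
    ).digest()
    return f"{signing_input}.{_b64url(signature)}"


def issue_token(role: str, user_id: str, user_name: str) -> str:
    """Hypothetical entry point: read credentials from the server environment."""
    # Placeholder variable names; set them on the server only.
    return create_cobrowse_jwt(
        os.environ["COBROWSE_SDK_KEY"],
        os.environ["COBROWSE_SDK_SECRET"],
        role,
        user_id,
        user_name,
    )
```

A backend handler might call `issue_token("customer", user_id, user_name)` or `issue_token("agent", user_id, user_name)` and return only the resulting token. Choose the role from the caller's authenticated session rather than from request input, so a customer cannot ask for an agent token. The payload is signed, not encrypted, so keep sensitive values out of it.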

See:

- [Authorization (official)](../references/authorization-official.md)
- [Get Started](../references/get-started-official.md)
