# Session Lifecycle

Typical flow:

1. Initialize the SDK on both the customer and agent pages.
2. Generate a role-specific JWT for each side (customer and agent).
3. The customer starts a session and receives a PIN.
4. The agent joins the session using that PIN.
5. Session events report the connected, disconnected, and ended states.
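
Steps 2 to 5 can be modeled as a small state machine. This is a minimal in-memory sketch of the ordering and role checks, and it does not use the Cobrowse SDK API. The names (`make_token`, `read_role`, `SessionModel`) and the `idle` and `waiting` states belong to this sketch. HS256 signing and the `role_type` claim (1 = customer, 2 = agent) follow the Cobrowse SDK docs.

```python
import base64
import hashlib
import hmac
import json
import secrets
import time

CUSTOMER = 1  # role_type value for the customer.
AGENT = 2  # role_type value for the agent.


def _b64url(data: bytes) -> str:
    # JWT segments use URL-safe base64 without padding.
    return base64.urlsafe_b64encode(data).rstrip(b"=").decode("ascii")


def _sign(secret: str, signing_input: str) -> str:
    digest = hmac.new(secret.encode(), signing_input.encode(), hashlib.sha256).digest()
    return _b64url(digest)


def make_token(secret: str, role_type: int, ttl: int = 3600) -> str:
    """Hypothetical helper: HS256 JWT with a `role_type` claim (step 2)."""
    now = int(time.time())
    header = _b64url(json.dumps({"alg": "HS256", "typ": "JWT"}).encode())
    payload = _b64url(json.dumps({"role_type": role_type, "iat": now, "exp": now + ttl}).encode())
    signing_input = f"{header}.{payload}"
    return f"{signing_input}.{_sign(secret, signing_input)}"


def read_role(secret: str, token: str) -> int:
    """Hypothetical helper: check signature and expiry, then return the role."""
    signing_input, _, signature = token.rpartition(".")
    if not hmac.compare_digest(signature, _sign(secret, signing_input)):
        raise PermissionError("bad signature")
    payload = signing_input.split(".")[1]
    # Restore the base64 padding that _b64url stripped.
    claims = json.loads(base64.urlsafe_b64decode(payload + "=" * (-len(payload) % 4)))
    if claims["exp"] <= time.time():
        raise PermissionError("token expired")
    return claims["role_type"]


class SessionModel:
    """Hypothetical model of the lifecycle, not an SDK class."""

    def __init__(self, secret: str):
        self.secret = secret
        self.state = "idle"  # Initial state of this model.
        self.pin = None
        self.events = []

    def _move(self, allowed: set, new_state: str) -> None:
        # Reject out-of-order transitions, then record the event (step 5).
        if self.state not in allowed:
            raise RuntimeError(f"cannot go from {self.state} to {new_state}")
        self.state = new_state
        self.events.append(new_state)

    def start(self, token: str) -> str:
        # Step 3: only the customer starts a session and receives the PIN.
        if read_role(self.secret, token) != CUSTOMER:
            raise PermissionError("customer token required")
        self._move({"idle"}, "waiting")
        self.pin = f"{secrets.randbelow(10**6):06d}"  # Sample PIN value.
        return self.pin

    def join(self, token: str, pin: str) -> None:
        # Step 4: the agent needs both an agent token and the matching PIN.
        if read_role(self.secret, token) != AGENT or pin != self.pin:
            raise PermissionError("agent token and valid PIN required")
        self._move({"waiting"}, "connected")

    def disconnect(self) -> None:
        self._move({"connected"}, "disconnected")

    def end(self) -> None:
        self._move({"waiting", "connected", "disconnected"}, "ended")


# Walk one session through start, join, drop, and end.
SECRET = "example-secret"  # Placeholder value.
session = SessionModel(SECRET)
agent_token = make_token(SECRET, AGENT)
pin = session.start(make_token(SECRET, CUSTOMER))
session.join(agent_token, pin)
session.disconnect()
session.end()
print(session.events)  # ['waiting', 'connected', 'disconnected', 'ended']
```

In this model `ended` is terminal, so a handler can clean up when it sees that state. Sign tokens on a server so the secret never reaches either page, and check the official reference for the other claims and the real event names.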

See:
- [Get Started](../get-started.md)
- [Features (official)](../references/features-official.md)
