# Two Roles Pattern

Zoom Cobrowse uses two roles:

- `role_type=1`: customer session
- `role_type=2`: agent session

Use a separate JWT for each role, and generate tokens on the server so the signing secret never reaches the browser.
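
A minimal Node.js sketch of server-side signing, one token per role. The `signCobrowseToken` helper is hypothetical. The token is signed with HS256, carries the claims `app_key`, `role_type`, `user_id`, `user_name`, `iat` and `exp`, and uses a 1-hour lifetime.

```javascript
const { createHmac } = require("node:crypto");

// Role values defined by the two roles pattern.
const ROLE = Object.freeze({ CUSTOMER: 1, AGENT: 2 });

// Serialize a JWT segment as base64url-encoded JSON.
const encodeSegment = (value) =>
  Buffer.from(JSON.stringify(value)).toString("base64url");

// Hypothetical helper. Server-side only, because it needs the secret.
function signCobrowseToken({ sdkKey, sdkSecret, roleType, userId, userName }) {
  if (roleType !== ROLE.CUSTOMER && roleType !== ROLE.AGENT) {
    throw new RangeError(`unsupported role_type: ${roleType}`);
  }
  const iat = Math.floor(Date.now() / 1000);
  // HS256 signing.
  const header = { alg: "HS256", typ: "JWT" };
  // Token claims, with a 1-hour lifetime.
  const payload = {
    app_key: sdkKey,
    role_type: roleType,
    user_id: userId,
    user_name: userName,
    iat,
    exp: iat + 60 * 60,
  };
  const signingInput = `${encodeSegment(header)}.${encodeSegment(payload)}`;
  const signature = createHmac("sha256", sdkSecret)
    .update(signingInput)
    .digest("base64url");
  return `${signingInput}.${signature}`;
}

// Placeholder credentials; load real values from server configuration.
const credentials = { sdkKey: "demo-key", sdkSecret: "demo-secret" };
const customerToken = signCobrowseToken({
  ...credentials,
  roleType: ROLE.CUSTOMER,
  userId: "customer-1",
  userName: "Demo Customer",
});
const agentToken = signCobrowseToken({
  ...credentials,
  roleType: ROLE.AGENT,
  userId: "agent-1",
  userName: "Demo Agent",
});
```

The server should pick `roleType` itself rather than read it from the request, otherwise a customer could ask for an agent token.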

## What Is Usually Created

In most real implementations, you create these objects in order:

1. **Customer session record** (server-side)
   - `session_id`
   - generated PIN (provisional until the customer SDK emits one)
   - status (`active`/`revoked`)
   - expiry timestamp
2. **Customer token** (`role_type=1`)
   - used by the customer browser SDK to start and share the session
3. **Agent token** (`role_type=2`)
   - created after PIN validation
   - used to load the agent desk iframe or a custom agent UI
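
The creation order above can be sketched as follows. The in-memory `Map`, the six-digit PIN format, the 30-minute expiry, the `pin` and `expires_at` field names, and all function names are hypothetical; `issueToken` stands in for real JWT signing.

```javascript
const { randomInt, randomUUID } = require("node:crypto");

// Assumption: an in-memory store keyed by session_id.
const sessions = new Map();

// Hypothetical stand-in for JWT signing; returns a readable label, not a JWT.
const issueToken = (roleType, sessionId) => `token:${roleType}:${sessionId}`;

// Steps 1 and 2: store the session record, then issue the customer token.
function startCustomerSession(now = Date.now()) {
  const record = {
    session_id: randomUUID(),
    // Assumption: six digits. Provisional until the SDK emits its PIN.
    pin: String(randomInt(0, 1_000_000)).padStart(6, "0"),
    status: "active",
    expires_at: now + 30 * 60 * 1000, // assumption: 30 minutes
  };
  sessions.set(record.session_id, record);
  return { record, customerToken: issueToken(1, record.session_id) };
}

// Step 3: issue the agent token only for an active, unexpired matching PIN.
function connectAgent(pin, now = Date.now()) {
  const record = [...sessions.values()].find(
    (r) => r.pin === pin && r.status === "active" && r.expires_at > now,
  );
  return record ? issueToken(2, record.session_id) : null;
}

const { record, customerToken } = startCustomerSession();
const agentToken = connectAgent(record.pin);
```

The sketch does not handle PIN collisions or limit failed attempts; a short numeric PIN needs both in production.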

## PIN Source of Truth

In practice, the PIN to give agents is the value emitted by this customer SDK event:

- `session.on("pincode_updated", ...)`

Do not use placeholder or provisional PINs from pre-start backend records in user-facing flows.
Always show one clearly labeled PIN in the UI (for example, "Support PIN") and reuse that same value in agent links.
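
A small sketch of driving the label, the agent link, and the backend record from that one event. The `payload.pincode` field, the `/agent?pin=` link format, `bindSupportPin`, and its three callbacks are assumptions; a Node.js `EventEmitter` stands in for the real SDK session so the example runs on its own.

```javascript
const { EventEmitter } = require("node:events");

// Hypothetical helper: pass the emitted PIN to every place that uses it.
function bindSupportPin(session, { showPin, showAgentLink, savePin }) {
  session.on("pincode_updated", (payload) => {
    const pin = payload.pincode; // assumption: check the SDK's payload shape
    showPin(`Support PIN: ${pin}`);
    // Assumption: the agent page reads the PIN from a query parameter.
    showAgentLink(`/agent?${new URLSearchParams({ pin })}`);
    savePin(pin); // hypothetical: report the PIN to your backend
  });
}

// Stand-in for the customer SDK session, plus an object recording the output.
const session = new EventEmitter();
const view = {};
bindSupportPin(session, {
  showPin: (text) => { view.label = text; },
  showAgentLink: (href) => { view.link = href; },
  savePin: (pin) => { view.saved = pin; },
});

session.emit("pincode_updated", { pincode: "123456" });
```

If your backend validates agent PINs against its own session record, that record likely needs the emitted value too, which is what `savePin` covers here.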

## Recommended Endpoint Split

- `POST /api/customer/start` -> create the session record, customer token, and provisional PIN
- `POST /api/agent/connect` -> validate the PIN and issue the agent token
- `POST /api/session/revoke` -> end the session
- `GET /api/session/list` -> list sessions for operational visibility
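
One way to sketch this split is a framework-agnostic route table. Only the four routes come from this page; the request and response shapes, status codes, PIN format, in-memory store, `issueToken`, and `handle` are assumptions. Caller authentication and expiry checks are left out for brevity.

```javascript
const { randomInt, randomUUID } = require("node:crypto");

const sessions = new Map(); // assumption: in-memory store keyed by session_id

// Hypothetical stand-in for JWT signing; returns a readable label, not a JWT.
const issueToken = (roleType, sessionId) => `token:${roleType}:${sessionId}`;

// Assumption: all body shapes and status codes below.
const routes = {
  // Returns only the customer token (role_type=1).
  "POST /api/customer/start": () => {
    const session_id = randomUUID();
    const pin = String(randomInt(0, 1_000_000)).padStart(6, "0");
    sessions.set(session_id, { session_id, pin, status: "active" });
    const token = issueToken(1, session_id);
    return { status: 201, body: { session_id, pin, token } };
  },

  // Returns only the agent token (role_type=2), after the PIN check.
  "POST /api/agent/connect": ({ pin }) => {
    const match = [...sessions.values()].find(
      (s) => s.pin === pin && s.status === "active",
    );
    if (!match) return { status: 403, body: { error: "invalid PIN" } };
    return { status: 200, body: { token: issueToken(2, match.session_id) } };
  },

  // Marks the record revoked so its PIN stops validating.
  "POST /api/session/revoke": ({ session_id }) => {
    const record = sessions.get(session_id);
    if (!record) return { status: 404, body: { error: "unknown session" } };
    record.status = "revoked";
    return { status: 200, body: { session_id, status: record.status } };
  },

  // Omits PINs so a list response cannot be used to connect as an agent.
  "GET /api/session/list": () => ({
    status: 200,
    body: [...sessions.values()].map(({ session_id, status }) => ({
      session_id,
      status,
    })),
  }),
};

// Hypothetical dispatcher; call it from your HTTP framework of choice.
function handle(method, path, body = {}) {
  const route = routes[`${method} ${path}`];
  return route ? route(body) : { status: 404, body: { error: "not found" } };
}
```

In this sketch, revoking only blocks new agent tokens. It does not invalidate tokens that were already issued, and closing a live session through the SDK is not shown.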

See:
- [Get Started](../get-started.md)
- [Authorization (official)](../references/authorization-official.md)
