# Agent Integration

In an agent integration, the agent joins an active customer session by supplying that session's PIN and authenticating with an agent-role token.

See:
- [Get Started](../get-started.md)
- [Authorization (official)](../references/authorization-official.md)
