# Annotation Tools

To allow drawing and highlighting, enable the annotation settings when you initialize the SDK.
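
A minimal sketch of passing annotation settings at initialization. Annotation is toggled separately for the agent and the customer with `allowAgentAnnotation` and `allowCustomerAnnotation`, and `ZoomCobrowseSDK.init` takes a settings object and a callback. The type names and both helper functions are this example's own.

```typescript
// The two annotation options in the settings object.
interface AnnotationSettings {
  allowAgentAnnotation: boolean;
  allowCustomerAnnotation: boolean;
}

// The init callback receives { success, session, error }.
type InitCallback = (result: { success: boolean; session?: unknown; error?: unknown }) => void;

// Stand-in shape for ZoomCobrowseSDK.init(settings, callback).
type InitFn = (settings: AnnotationSettings, callback: InitCallback) => void;

// Hypothetical helper: each flag is false unless the caller overrides it.
function buildAnnotationSettings(
  overrides: Partial<AnnotationSettings> = {},
): AnnotationSettings {
  return {
    allowAgentAnnotation: overrides.allowAgentAnnotation ?? false,
    allowCustomerAnnotation: overrides.allowCustomerAnnotation ?? false,
  };
}

// Hypothetical helper: builds the settings, passes them to init, and returns them.
function initWithAnnotations(
  init: InitFn,
  callback: InitCallback,
  overrides: Partial<AnnotationSettings> = {},
): AnnotationSettings {
  const settings = buildAnnotationSettings(overrides);
  init(settings, callback);
  return settings;
}

// Usage with a stand-in init that only logs the settings it receives.
const logInit: InitFn = (settings) => console.log(JSON.stringify(settings));
initWithAnnotations(logInit, () => {}, { allowAgentAnnotation: true });
// prints {"allowAgentAnnotation":true,"allowCustomerAnnotation":false}
```

Defaulting both flags to `false` is a choice made in this sketch to keep annotation opt-in; the SDK's own defaults may differ. Passing `init` as a parameter lets you check the settings without loading the SDK.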

See:
- [Features (official)](../references/features-official.md)
- [API (official)](../references/api-official.md)
