# Auto-Reconnection

Implement reconnection handlers so a session can recover from transient network interruptions and page refreshes.
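
A minimal sketch of the network interruption case: retry with capped exponential backoff after a network drop. `JoinFn`, the helper functions, and the retry limits are all hypothetical and are not Cobrowse SDK APIs; the real join call and disconnect event would need to be wired in from the SDK documentation.

```typescript
// Hypothetical wrapper around the real SDK join call; rejects on failure.
type JoinFn = () => Promise<void>;
type WaitFn = (ms: number) => Promise<void>;

const MAX_ATTEMPTS = 5; // assumed retry limit

const waitMs: WaitFn = (ms) =>
  new Promise<void>((resolve) => setTimeout(resolve, ms));

// Delay doubles with each attempt and is capped at maxMs (assumed defaults).
function backoffDelay(attempt: number, baseMs = 500, maxMs = 10000): number {
  return Math.min(maxMs, baseMs * 2 ** attempt);
}

// Network interruption: retry the join until it succeeds or attempts run out.
async function reconnect(
  join: JoinFn,
  wait: WaitFn = waitMs,
): Promise<boolean> {
  for (let attempt = 0; attempt < MAX_ATTEMPTS; attempt++) {
    try {
      await join();
      return true;
    } catch {
      // No need to wait after the final failed attempt.
      if (attempt < MAX_ATTEMPTS - 1) await wait(backoffDelay(attempt));
    }
  }
  return false;
}
```

In this sketch, `reconnect` runs from the disconnect handler. For the refresh case, session recovery starts from the `ZoomCobrowseSDK.init` callback, which reads `session.getSessionInfo()`.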

See:
- [Get Started](../get-started.md)
- [Features (official)](../references/features-official.md)
