# BYOP Custom PIN

Bring Your Own PIN (BYOP) mode lets your application control how the PIN is generated and what format it takes, as part of your own application flow.
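
As a minimal sketch of the application-side work, the snippet below generates a random PIN, avoids reusing one that is still active, and checks the format of user input. It makes no SDK calls. The alphabet, the six-character length, the in-memory `active_pins` set, and the helper names (`generate_pin`, `is_valid_pin`) are all hypothetical, so confirm the PIN formats the SDK accepts before adopting them.

```python
import secrets

# Assumption: this format is illustrative, not an SDK requirement.
# The alphabet omits look-alike characters (0, 1, I, L, O).
PIN_ALPHABET = "ABCDEFGHJKMNPQRSTUVWXYZ23456789"
PIN_LENGTH = 6


def generate_pin(active_pins: set, max_attempts: int = 10) -> str:
    """Hypothetical helper: return an unused PIN and record it as active."""
    for _ in range(max_attempts):
        # secrets draws from a cryptographically secure source, unlike random.
        pin = "".join(secrets.choice(PIN_ALPHABET) for _ in range(PIN_LENGTH))
        if pin not in active_pins:
            active_pins.add(pin)
            return pin
    raise RuntimeError("could not generate a unique PIN")


def is_valid_pin(pin: str) -> bool:
    """Hypothetical helper: check format only, ignoring case and outer spaces."""
    candidate = pin.strip().upper()
    return len(candidate) == PIN_LENGTH and all(
        char in PIN_ALPHABET for char in candidate
    )


# Assumption: an in-memory set stands in for your application's PIN store.
active_pins: set = set()
pin = generate_pin(active_pins)
print(pin, is_valid_pin(pin))
```

An unpredictable source matters here because a guessable PIN is easier to misuse. A real deployment would likely replace the set with a shared store and release each PIN when its session ends.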

See:
- [Authorization (official)](../references/authorization-official.md)
- [Get Started](../get-started.md)
