# Customer Integration

A customer-side integration should initialize the SDK, fetch a server-generated token, and then start a session.
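
A minimal sketch of that ordering, assuming the SDK is wrapped in a small promise-based adapter. `CobrowseAdapter`, `CobrowseSession`, `init`, `start`, the `token` option, `HttpPost`, `tokenUrl`, and the `{ token }` response shape are all hypothetical names for illustration, not the SDK's actual API. Check the official API reference for the real method names and parameters.

```typescript
// Hypothetical adapter shapes (assumption): map these onto the real SDK calls.
interface CobrowseSession {
  start(options: { token: string }): Promise<void>;
}

interface CobrowseAdapter {
  init(): Promise<CobrowseSession>;
}

// Hypothetical minimal HTTP shape: the subset of a fetch Response used here.
type HttpPost = (url: string) => Promise<{
  ok: boolean;
  status: number;
  json(): Promise<unknown>;
}>;

// Request a token from your own backend.
// Assumption: the endpoint responds with JSON of the form { "token": "..." }.
async function fetchToken(post: HttpPost, tokenUrl: string): Promise<string> {
  const res = await post(tokenUrl);
  if (!res.ok) {
    throw new Error(`Token request failed with status ${res.status}`);
  }
  const body = (await res.json()) as { token?: unknown } | null;
  const token = body?.token;
  if (typeof token !== "string" || token.length === 0) {
    throw new Error("Token response did not contain a token");
  }
  return token;
}

// Run the three steps in order; a failure at any step rejects the promise
// and skips the remaining steps.
async function startCustomerSession(
  sdk: CobrowseAdapter,
  post: HttpPost,
  tokenUrl: string,
): Promise<CobrowseSession> {
  const session = await sdk.init(); // 1. initialize the SDK
  const token = await fetchToken(post, tokenUrl); // 2. fetch the server-generated token
  await session.start({ token }); // 3. start the session
  return session;
}
```

In a browser, `post` can be `(url) => fetch(url, { method: "POST" })`. The page only ever receives the finished token, so whatever credential the server uses to generate it stays on the server, and a failed token request stops the flow before a session starts.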

See:
- [Get Started](../get-started.md)
- [API (official)](../references/api-official.md)
