# Multi-Tab Persistence

A Cobrowse session can continue across browser tabs when two conditions hold: the integration is configured for multi-tab persistence, and the browser's constraints are met.
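
To illustrate the general idea, here is a minimal sketch of one way a new tab could discover a session started in another tab. It assumes the tabs share a `localStorage`-like store, which is a stand-in technique and not necessarily how the Cobrowse SDK persists state. `SharedSessionRecord`, `STORAGE_KEY`, `saveSession`, `findResumableSession`, and the expiry field are hypothetical names, not SDK APIs.

```typescript
// Hypothetical record shape (assumption, not a Cobrowse SDK type).
interface SharedSessionRecord {
  sessionId: string;
  expiresAtMs: number;
}

// Subset of the Web Storage interface; window.localStorage satisfies it.
interface KeyValueStore {
  getItem(key: string): string | null;
  setItem(key: string, value: string): void;
  removeItem(key: string): void;
}

// Hypothetical key name (assumption).
const STORAGE_KEY = "example.cobrowse.session";

// Called by the tab that starts the session. Returns false if the write fails,
// for example when the storage quota is exceeded.
function saveSession(
  store: KeyValueStore,
  sessionId: string,
  ttlMs: number,
  nowMs: number,
): boolean {
  const record: SharedSessionRecord = { sessionId, expiresAtMs: nowMs + ttlMs };
  try {
    store.setItem(STORAGE_KEY, JSON.stringify(record));
    return true;
  } catch {
    return false;
  }
}

// Called by a newly opened tab. Returns the session ID to resume, or null
// if the record is missing, unreadable, malformed, or expired.
function findResumableSession(store: KeyValueStore, nowMs: number): string | null {
  try {
    const raw = store.getItem(STORAGE_KEY);
    if (raw === null) return null;
    const record = JSON.parse(raw) as Partial<SharedSessionRecord> | null;
    if (
      record &&
      typeof record.sessionId === "string" &&
      typeof record.expiresAtMs === "number" &&
      record.expiresAtMs > nowMs
    ) {
      return record.sessionId;
    }
    // Remove expired or wrongly shaped records so later tabs skip them.
    store.removeItem(STORAGE_KEY);
    return null;
  } catch {
    // Storage errors and invalid JSON both mean there is nothing to resume.
    return null;
  }
}
```

In a page, the calls would look like `saveSession(window.localStorage, id, ttlMs, Date.now())` in the first tab and `findResumableSession(window.localStorage, Date.now())` in the next. The sketch assumes `localStorage` because it is shared by tabs on the same origin, while `sessionStorage` is scoped to a single tab. Reading `window.localStorage` can itself throw when the browser blocks storage, so callers may want to guard that access and treat a `null` result as "start a new session".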

See:
- [Features (official)](../references/features-official.md)
- [Get Started](../get-started.md)
