# Privacy Masking

Configure masking selectors for sensitive customer fields so agents cannot view protected values.
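
A minimal sketch of collecting those selectors in one place. The SDK accepts them as a single comma-separated CSS selector list in `piiMask.maskCssSelectors`, with `maskType` set to `"custom_input"`. `MaskingConfig`, `buildMaskingConfig`, and the example selectors are this example's own names, not SDK options.

```typescript
// Shape of the piiMask part of the SDK settings.
interface MaskingConfig {
  piiMask: {
    maskType: "custom_input";
    maskCssSelectors: string; // Comma-separated CSS selector list.
  };
}

// Hypothetical selectors: replace with ones that match your page's markup.
const SENSITIVE_SELECTORS: string[] = [
  "#ssn",
  ".card-number",
  'input[type="password"]',
  "[data-sensitive]",
];

// Hypothetical helper: trims entries, drops blanks and duplicates, then joins them.
function buildMaskingConfig(selectors: string[]): MaskingConfig {
  const cleaned = selectors
    .map((s) => s.trim())
    .filter((s, i, all) => s.length > 0 && all.indexOf(s) === i);

  // Fail loudly instead of returning a config that masks nothing.
  if (cleaned.length === 0) {
    throw new Error("At least one masking selector is required");
  }
  return {
    piiMask: { maskType: "custom_input", maskCssSelectors: cleaned.join(", ") },
  };
}

const maskingConfig = buildMaskingConfig(SENSITIVE_SELECTORS);
console.log(maskingConfig.piiMask.maskCssSelectors);
// #ssn, .card-number, input[type="password"], [data-sensitive]
```

An attribute selector such as `[data-sensitive]` keeps matching when class names change during a restyle. To confirm the list matches the intended fields, pass it to `document.querySelectorAll` on the customer page; that call throws a `SyntaxError` if any selector in the list is invalid.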

See:
- [Features (official)](../references/features-official.md)
- [Get Started](../get-started.md)
