# Remote Assist

Remote assist lets an agent perform approved interactions (for example, scrolling) during an active cobrowse session.

See:
- [Features (official)](../references/features-official.md)
- [API (official)](../references/api-official.md)
