# Session Events

Subscribe to the Cobrowse SDK's session events to track session lifecycle transitions and keep your UI in sync with the current session state.
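
One way to wire this up is to map each event to a UI state and re-render only when that state changes. This is a minimal sketch: the event names and the `on(event, handler)` shape come from the SDK, while the UI states and the `trackSession` and `FakeSession` helpers are hypothetical.

```typescript
// A subset of the SDK's session event names.
type SessionEvent =
  | "session_started"
  | "agent_joined"
  | "agent_left"
  | "session_ended"
  | "session_error";

// Hypothetical states the UI knows how to display.
type UiState = "idle" | "waiting" | "sharing" | "ended" | "error";

// The session object exposes an on(event, handler) subscription.
interface SessionLike {
  on(event: SessionEvent, handler: () => void): void;
}

// Each event moves the UI to exactly one state.
const NEXT_STATE: Record<SessionEvent, UiState> = {
  session_started: "waiting",
  agent_joined: "sharing",
  agent_left: "waiting",
  session_ended: "ended",
  session_error: "error",
};

// Hypothetical helper: subscribes to every event, calls render on each state
// change, and returns a getter for the current state.
function trackSession(
  source: SessionLike,
  render: (state: UiState) => void
): () => UiState {
  let state: UiState = "idle";
  render(state);
  for (const name of Object.keys(NEXT_STATE) as SessionEvent[]) {
    source.on(name, () => {
      if (state === "ended") return; // ignore events that arrive after the end
      const next = NEXT_STATE[name];
      if (next === state) return; // skip redundant re-renders
      state = next;
      render(state);
    });
  }
  return () => state;
}

// Hypothetical stand-in for the SDK session so the sketch runs on its own.
class FakeSession implements SessionLike {
  private handlers: Partial<Record<SessionEvent, Array<() => void>>> = {};

  on(event: SessionEvent, handler: () => void): void {
    const list = this.handlers[event] || [];
    list.push(handler);
    this.handlers[event] = list;
  }

  emit(event: SessionEvent): void {
    (this.handlers[event] || []).forEach((handler) => handler());
  }
}

// Usage: record every state the UI is asked to render.
const fakeSession = new FakeSession();
const rendered: UiState[] = [];
const getState = trackSession(fakeSession, (state) => {
  rendered.push(state);
});

fakeSession.emit("session_started");
fakeSession.emit("agent_joined");
fakeSession.emit("session_ended");
fakeSession.emit("agent_left"); // late event, ignored

console.log(rendered.join(" -> ")); // prints "idle -> waiting -> sharing -> ended"
```

Keeping the mapping in one table makes it easy to see which events the UI handles, and treating `ended` as terminal stops a late event from moving the UI back to an active state.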

See:
- [API (official)](../references/api-official.md)
- [Features (official)](../references/features-official.md)
