# Get Started with Zoom Cobrowse SDK

Complete setup guide from credentials to your first cobrowse session.

## Overview

In a cobrowse session, there are **two roles**:

- **Customer** (`role_type=1`) – Shares a web page that has the SDK integrated
- **Agent** (`role_type=2`) – Uses an embedded iframe to interact with the customer

This guide shows you how to set up a **customer-initiated session** (the most common pattern).

## Step 1: Get SDK Credentials

### Requirements

1. **Zoom Workplace Account** with SDK Universal Credit
   - See [Build platform - create or update account](https://developers.zoom.us/docs/build/account/) for details

2. **Video SDK App** in Zoom Marketplace
   - Cobrowse SDK is a **feature of Video SDK** (not a separate product)

### Get Your Credentials

1. Access your SDK account web portal:
   - In your Zoom Workplace account, go to **Advanced** > **Zoom CPaaS** > **Manage**

2. Click **Build App**

3. Locate your **SDK credentials** in the Cobrowse tab

You'll receive **4 credentials**:

| Credential | Type | Purpose |
|------------|------|---------|
| **SDK Key** | Public | Used in CDN URL and JWT `app_key` claim |
| **SDK Secret** | Private | Used to sign JWTs (server-side only) |
| **API Key** | Private | REST API authentication (optional) |
| **API Secret** | Private | REST API authentication (optional) |

**Save these credentials securely** - you'll need them in the next step.
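
One way to keep the public and private credentials apart is to load them on the server and expose only the SDK Key to the browser. This is a minimal Node.js sketch: `loadCredentials` is a hypothetical helper, `ZOOM_SDK_KEY` and `ZOOM_SDK_SECRET` match the `.env` names used in Step 2, and `ZOOM_API_KEY` / `ZOOM_API_SECRET` are assumed names for the optional pair.

```javascript
// Hypothetical helper: split credentials into browser-safe and server-only groups.
function loadCredentials(env) {
  // The SDK pair is required; the API pair is optional.
  const missing = ['ZOOM_SDK_KEY', 'ZOOM_SDK_SECRET'].filter((name) => !env[name]);
  if (missing.length > 0) {
    throw new Error(`Missing credentials: ${missing.join(', ')}`);
  }

  return {
    // Public: safe to send to the page for the CDN URL
    browser: { sdkKey: env.ZOOM_SDK_KEY },
    // Private: never include these in a response or client bundle
    server: {
      sdkSecret: env.ZOOM_SDK_SECRET,
      apiKey: env.ZOOM_API_KEY ?? null,       // assumed variable name
      apiSecret: env.ZOOM_API_SECRET ?? null  // assumed variable name
    }
  };
}
```

Call it once at startup, for example `loadCredentials(process.env)`, so a missing value fails immediately instead of at the first token request.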

## Step 2: Generate JWT Tokens

Both customers and agents require JSON Web Tokens (JWTs) for authentication.

### JWT Structure

All JWTs have the same header:

```json
{
  "alg": "HS256",
  "typ": "JWT"
}
```

The payload differs by role:

**Customer JWT payload** (role_type=1):
```json
{
  "user_id": "user1_customer",
  "app_key": "YOUR_SDK_KEY",
  "role_type": 1,
  "user_name": "customer",
  "exp": 1723103759,
  "iat": 1723102859
}
```

**Agent JWT payload** (role_type=2):
```json
{
  "user_id": "user2_agent",
  "app_key": "YOUR_SDK_KEY",
  "role_type": 2,
  "user_name": "agent",
  "exp": 1723103759,
  "iat": 1723102859
}
```

### JWT Payload Fields

| Field | Required | Description |
|-------|----------|-------------|
| `app_key` | Yes | Your Zoom SDK Key (not API Key) |
| `role_type` | Yes | User role: `1` = customer, `2` = agent |
| `iat` | Yes | Token issue timestamp (epoch seconds) |
| `exp` | Yes | Token expiration timestamp (epoch seconds). Token lifetime: min 30 minutes, max 48 hours |
| `user_id` | Yes | Uniquely identifiable user ID |
| `user_name` | Yes | User name (max 80 characters) |
| `enable_byop` | Optional | Enable Bring Your Own PIN: `1` = yes, `0` or omit = no |
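
The field rules in this table can be enforced before signing. The sketch below uses a hypothetical `buildPayload` helper and assumes the 30-minute and 48-hour limits are measured as `exp - iat`; the one-hour default lifetime is an arbitrary choice.

```javascript
// Assumption: the lifetime limits apply to exp - iat, in seconds.
const MIN_TTL_SECONDS = 30 * 60;       // 30 minutes
const MAX_TTL_SECONDS = 48 * 60 * 60;  // 48 hours

// Hypothetical helper: build a payload that satisfies the field table.
function buildPayload({
  sdkKey,
  role,
  userId,
  userName,
  ttlSeconds = 3600,
  enableByop = false,
  now = Date.now()
}) {
  if (role !== 1 && role !== 2) {
    throw new RangeError('role must be 1 (customer) or 2 (agent)');
  }
  if (!userName || userName.length > 80) {
    throw new RangeError('userName must be 1-80 characters');
  }
  if (ttlSeconds < MIN_TTL_SECONDS || ttlSeconds > MAX_TTL_SECONDS) {
    throw new RangeError('token lifetime must be between 30 minutes and 48 hours');
  }

  // Date.now() returns milliseconds; JWT timestamps are seconds
  const iat = Math.floor(now / 1000);
  const payload = {
    user_id: userId,
    app_key: sdkKey,
    role_type: role,
    user_name: userName,
    iat,
    exp: iat + ttlSeconds
  };

  // Omitting the claim is equivalent to 0, so only set it when enabled
  if (enableByop) payload.enable_byop = 1;
  return payload;
}
```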

### Sign the JWT

Sign the JWT with your SDK Secret (not API Secret):

```javascript
HMACSHA256(
  base64UrlEncode(header) + '.' + base64UrlEncode(payload),
  ZOOM_SDK_SECRET
);
```
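
Since the SDK Secret and API Secret are easy to mix up, it can help to recompute the signature locally when a token is rejected. This is a debugging sketch with a hypothetical `inspectToken` helper; it assumes an HS256 token and does not reproduce Zoom's own validation.

```javascript
const { createHmac, timingSafeEqual } = require('node:crypto');

// Hypothetical debugging helper: check the HS256 signature and decode the claims.
// It does not check exp, alg, or any other claim.
function inspectToken(token, secret) {
  const parts = token.split('.');
  if (parts.length !== 3) {
    throw new Error('Expected header.payload.signature');
  }
  const [header, payload, signature] = parts;

  // Recompute the HMAC over the first two segments
  const expected = createHmac('sha256', secret).update(`${header}.${payload}`).digest();
  const actual = Buffer.from(signature, 'base64url');

  // timingSafeEqual throws on unequal lengths, so compare lengths first
  const validSignature = actual.length === expected.length && timingSafeEqual(actual, expected);
  const claims = JSON.parse(Buffer.from(payload, 'base64url').toString('utf8'));
  return { validSignature, claims };
}
```

Run it on the server with the SDK Secret. If `validSignature` is `false`, the token was signed with a different secret or altered after signing.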

### Set Up a Token Server

**CRITICAL**: JWT signing must happen **server-side** to protect your SDK Secret.

Use the official auth endpoint sample:

```bash
# Clone the sample
git clone https://github.com/zoom/cobrowsesdk-auth-endpoint-sample.git
cd cobrowsesdk-auth-endpoint-sample

# Install dependencies
npm install

# Create .env file
cat > .env << EOF
ZOOM_SDK_KEY=your_sdk_key_here
ZOOM_SDK_SECRET=your_sdk_secret_here
PORT=4000
EOF

# Start the server
npm start
```

The examples in this guide use `https://YOUR_TOKEN_SERVICE_BASE_URL` as a placeholder. Replace it with the base URL where your token service is running.

**Token Request:**
```javascript
// POST https://YOUR_TOKEN_SERVICE_BASE_URL
{
  "role": 1,           // 1 = customer, 2 = agent
  "userId": "user123",
  "userName": "John Doe"
}

// Response
{
  "token": "eyJhbGciOiJIUzI1NiIs..."
}
```
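
To show how that request maps to that response, here is a minimal sketch of a token endpoint using only Node.js built-ins. It is not the official sample's code: `handleTokenRequest`, `createTokenServer`, and the `isAgent` check are hypothetical, the one-hour lifetime is an arbitrary choice, and CORS handling is omitted.

```javascript
const { createHmac } = require('node:crypto');
const http = require('node:http');

const encode = (obj) => Buffer.from(JSON.stringify(obj)).toString('base64url');

// Hypothetical: turn a parsed request body into an HTTP status and JSON body.
function handleTokenRequest({ role, userId, userName }, env, callerIsAgent) {
  if ((role !== 1 && role !== 2) || !userId || !userName) {
    return { status: 400, body: { error: 'role, userId and userName are required' } };
  }
  // Assumption: only authenticated staff should receive agent tokens
  if (role === 2 && !callerIsAgent) {
    return { status: 403, body: { error: 'agent login required' } };
  }

  const iat = Math.floor(Date.now() / 1000);
  const input = encode({ alg: 'HS256', typ: 'JWT' }) + '.' + encode({
    user_id: userId,
    app_key: env.ZOOM_SDK_KEY,
    role_type: role,
    user_name: userName,
    iat,
    exp: iat + 3600
  });
  const signature = createHmac('sha256', env.ZOOM_SDK_SECRET).update(input).digest('base64url');
  return { status: 200, body: { token: `${input}.${signature}` } };
}

// Hypothetical: isAgent(req) is your own login check and returns a boolean.
function createTokenServer(env, isAgent) {
  return http.createServer((req, res) => {
    if (req.method !== 'POST') {
      res.writeHead(405).end();
      return;
    }
    let raw = '';
    req.on('data', (chunk) => { raw += chunk; });
    req.on('end', () => {
      let result;
      try {
        result = handleTokenRequest(JSON.parse(raw), env, isAgent(req));
      } catch {
        result = { status: 400, body: { error: 'invalid request' } };
      }
      res.writeHead(result.status, { 'Content-Type': 'application/json' });
      res.end(JSON.stringify(result.body));
    });
  });
}
```

The `role` value comes from the browser, so without a check like `isAgent` any caller could request an agent token. Start the sketch with `createTokenServer(process.env, isAgent).listen(process.env.PORT)`.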

**See also**: [JWT Authentication Concept](concepts/jwt-authentication.md)

## Step 3: Integrate the Customer SDK

The customer integrates the Cobrowse SDK into their website using the **CDN**.

> **Critical PIN Rule**
>
> The PIN that agents should use comes from the customer SDK's `pincode_updated` event.
> Do not show or rely on provisional PIN values from backend or session placeholders.
> In the UI, display one explicit value (for example, **Support PIN**) and pass only that value to the agent flow.
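
One way to follow this rule is to let the `pincode_updated` listener be the only code that writes the PIN. In this sketch, `trackSupportPin` and the `render` callback are hypothetical; `session.on` and `payload.pincode` are used as in the complete customer example in this step.

```javascript
// Hypothetical helper: keep a single source of truth for the support PIN.
function trackSupportPin(session, render) {
  // Stays null until the SDK reports a PIN, so no placeholder is ever shown
  let supportPin = null;

  session.on('pincode_updated', (payload) => {
    supportPin = payload.pincode;
    render(`Support PIN: ${supportPin}`);
  });

  // Read-only accessor for code that passes the PIN to the agent flow
  return () => supportPin;
}
```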

### Load the SDK

Include the SDK snippet in the `<head>` tag of your HTML page:

```html
<script type="module">
  const ZOOM_SDK_KEY = 'YOUR_SDK_KEY';
  
  (function (r, a, b, f, c, d) {
    r[f] = r[f] || {
      init: function () {
        r.ZoomCobrowseSDKInitArgs = arguments;
      },
    };
    var fragment = a.createDocumentFragment();
    function loadJs(url) {
      c = a.createElement(b);
      d = a.getElementsByTagName(b)[0];
      c.async = false;
      c.src = url;
      fragment.appendChild(c);
    }
    loadJs(
      `https://us01-zcb.zoom.us/static/resource/sdk/${ZOOM_SDK_KEY}/js/2.13.2`
    );
    d.parentNode.insertBefore(fragment, d);
  })(window, document, 'script', 'ZoomCobrowseSDK');
</script>
```

### SDK Version

Set the SDK version in the last segment of the CDN URL, using semantic versioning:

- **Fixed version**: `js/2.13.2` - Loads exactly version 2.13.2
- **Latest patch**: `js/2.13.x` - Loads the latest version that is `>=2.13.0` and `<2.14.0`

**Current version**: 2.13.2 (as of February 2026)
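
If the version comes from configuration, a small check can catch typos before the script tag is created. This sketch reuses the CDN URL from the loader snippet; `buildSdkUrl` is a hypothetical helper, and it checks for the two formats listed above.

```javascript
// Matches the two formats listed above: MAJOR.MINOR.PATCH and MAJOR.MINOR.x
const VERSION_PATTERN = /^\d+\.\d+\.(\d+|x)$/;

// Hypothetical helper: build the CDN URL for a given SDK Key and version.
function buildSdkUrl(sdkKey, version) {
  if (!VERSION_PATTERN.test(version)) {
    throw new Error(`Unsupported version format: ${version}`);
  }
  return `https://us01-zcb.zoom.us/static/resource/sdk/${sdkKey}/js/${version}`;
}
```

A fixed version changes only when you edit it, while `2.13.x` picks up patch releases without a deploy.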

### Initialize the SDK

```javascript
const settings = {
  allowCustomerAnnotation: true,
  piiMask: { maskType: 'all_input' },
};

ZoomCobrowseSDK.init(settings, function ({ success, session, error }) {
  if (success) {
    console.log("SDK initialized successfully");
    // session object is now available
  } else {
    console.error("SDK init failed:", error);
  }
});
```
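
Because `session` is only available inside the callback, you may prefer to wrap `init` in a promise. This is a minimal sketch: `initCobrowse` is a hypothetical wrapper, not part of the SDK.

```javascript
// Hypothetical wrapper: resolve with the session, or reject with the SDK error.
function initCobrowse(sdk, settings) {
  return new Promise((resolve, reject) => {
    sdk.init(settings, ({ success, session, error }) => {
      if (success) {
        resolve(session);
      } else {
        reject(error);
      }
    });
  });
}
```

In a module script, `const session = await initCobrowse(ZoomCobrowseSDK, settings);` then makes `session` available to the code that follows.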

### Start a Session

```javascript
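// Run inside an async function or a module script (uses await)
// Fetch JWT from your server
const response = await fetch('https://YOUR_TOKEN_SERVICE_BASE_URL', {
  method: 'POST',
  headers: { 'Content-Type': 'application/json' },
  body: JSON.stringify({
    role: 1,
    userId: 'customer_' + Date.now(),
    userName: 'Customer'
  })
});

// fetch() does not reject on HTTP error statuses, so check explicitly
if (!response.ok) {
  throw new Error(`Token request failed: ${response.status}`);
}
const { token } = await response.json();

// Start cobrowse session (`session` comes from the init callback)
session.start({ sdkToken: token });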
```

### Complete Customer Example

```html
<!DOCTYPE html>
<html>
<head>
  <title>Customer - Cobrowse Support</title>
  <script type="module">
    const ZOOM_SDK_KEY = 'YOUR_SDK_KEY';
    
    // Load SDK from CDN
    (function(r, a, b, f, c, d) {
      r[f] = r[f] || { init: function() { r.ZoomCobrowseSDKInitArgs = arguments }};
      var fragment = a.createDocumentFragment();
      function loadJs(url) {
        c = a.createElement(b);
        d = a.getElementsByTagName(b)[0];
        c["async"] = false;
        c.src = url;
        fragment.appendChild(c);
      }
      loadJs(`https://us01-zcb.zoom.us/static/resource/sdk/${ZOOM_SDK_KEY}/js/2.13.2`);
      d.parentNode.insertBefore(fragment, d);
    })(window, document, "script", "ZoomCobrowseSDK");
  </script>
</head>
<body>
  <h1>Need Help?</h1>
  <button id="cobrowse-btn" disabled>Loading...</button>
  <div id="pin-display"></div>
  
  <script type="module">
    let sessionRef = null;
    
    const settings = {
      allowAgentAnnotation: true,
      allowCustomerAnnotation: true,
      piiMask: {
        maskType: "custom_input",
        maskCssSelectors: ".sensitive-field"
      }
    };
    
    ZoomCobrowseSDK.init(settings, function({ success, session, error }) {
      if (success) {
        sessionRef = session;
        
        // Listen for PIN code
        session.on("pincode_updated", (payload) => {
          console.log("PIN Code:", payload.pincode);
          // This is the authoritative PIN for agent join
          document.getElementById("pin-display").innerHTML = 
            `<p><strong>Your PIN:</strong> ${payload.pincode}</p>
             <p>Share this with your support agent</p>`;
        });
        
        // Enable button
        document.getElementById("cobrowse-btn").disabled = false;
        document.getElementById("cobrowse-btn").innerText = "Start Support Session";
      } else {
        console.error("SDK init failed:", error);
      }
    });
    
    // Handle button click
    document.getElementById("cobrowse-btn").addEventListener("click", async () => {
      try {
        // Fetch JWT from your server
        const response = await fetch("https://YOUR_TOKEN_SERVICE_BASE_URL", {
          method: "POST",
          headers: { "Content-Type": "application/json" },
          body: JSON.stringify({
            role: 1,
            userId: "customer_" + Date.now(),
            userName: "Customer"
          })
        });
        if (!response.ok) {
          throw new Error(`Token request failed: ${response.status}`);
        }
        const { token } = await response.json();
        
        // Start session
        sessionRef.start({ sdkToken: token });
      } catch (error) {
        console.error("Failed to start session:", error);
      }
    });
  </script>
</body>
</html>
```

## Step 4: Use Zoom-Hosted Agent Portal

Agents connect to cobrowse sessions through the Zoom-hosted agent portal, which you embed in your page as an iframe.

### Agent Portal Iframe

```html
<!DOCTYPE html>
<html>
<head>
  <title>Agent Portal</title>
</head>
<body>
  <h1>Agent Support Portal</h1>
  <iframe 
    id="agent-iframe"
    width="1024" 
    height="768"
    src=""
    allow="autoplay *; camera *; microphone *; display-capture *; geolocation *;"
  ></iframe>
  
  <script>
    async function connectAgent() {
      try {
        // Fetch JWT from your server
        const response = await fetch("https://YOUR_TOKEN_SERVICE_BASE_URL", {
          method: "POST",
          headers: { "Content-Type": "application/json" },
          body: JSON.stringify({
            role: 2,
            userId: "agent_" + Date.now(),
            userName: "Support Agent"
          })
        });
        if (!response.ok) {
          throw new Error(`Token request failed: ${response.status}`);
        }
        const { token } = await response.json();
        
        // Load Zoom agent portal with token
        const iframe = document.getElementById("agent-iframe");
        iframe.src = `https://us01-zcb.zoom.us/sdkapi/zcb/frame-templates/desk?access_token=${token}`;
      } catch (error) {
        console.error("Failed to connect agent:", error);
      }
    }
    
    // Auto-connect on page load
    connectAgent();
  </script>
</body>
</html>
```

### Iframe Permissions

The `allow` attribute must include these permissions:

- `autoplay *` - Auto-play media
- `camera *` - Camera access
- `microphone *` - Microphone access
- `display-capture *` - Screen capture
- `geolocation *` - Location services
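
If you create the iframe from script, building both attributes in one place makes it harder to drop a permission. This sketch reuses the portal URL and permission list from this step; `buildAgentIframeAttributes` is a hypothetical helper.

```javascript
const AGENT_PORTAL_URL = 'https://us01-zcb.zoom.us/sdkapi/zcb/frame-templates/desk';
const REQUIRED_PERMISSIONS = ['autoplay', 'camera', 'microphone', 'display-capture', 'geolocation'];

// Hypothetical helper: return the src and allow values for the agent iframe.
function buildAgentIframeAttributes(token) {
  const url = new URL(AGENT_PORTAL_URL);
  url.searchParams.set('access_token', token);

  return {
    src: url.toString(),
    // Each entry has the form "feature *;"
    allow: REQUIRED_PERMISSIONS.map((name) => `${name} *;`).join(' ')
  };
}
```

Set `allow` before `src`, since a change to `allow` only takes effect the next time the iframe navigates.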

## Step 5: Test the Cobrowse SDK

### Testing Steps

1. **Open two browsers** (or use incognito + normal mode):
   - Browser A: Customer page
   - Browser B: Agent page

2. **Customer browser**:
   - Open the customer page
   - Click the "Start Support Session" button
   - Note the 6-digit PIN displayed

3. **Agent browser**:
   - Open the agent page
   - Enter the PIN in the iframe

4. **Verify connection**:
   - Agent should now see the customer's browser
   - Both sides should show "Connected" status

5. **Test features**:
   - **Annotations**: Agent can draw on the screen
   - **Data masking**: Masked fields show asterisks for agent
   - **Remote assist**: Agent can scroll the page (if enabled)

6. **End session**:
   - Either side can click "End Session" to terminate

### Troubleshooting Test Issues

| Issue | Solution |
|-------|----------|
| SDK doesn't load | Verify SDK Key is correct in CDN URL |
| PIN not showing | Check the browser console for errors and confirm a `pincode_updated` listener is registered |
| Agent can't connect | Verify the PIN is correct and the session is still active |
| Connection fails | Verify the page is served over HTTPS (or from a loopback host for development) |
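
The HTTPS check in the last row can be automated with a quick startup warning. This sketch uses a hypothetical `isSupportedOrigin` helper, and the list of loopback hostnames is an assumption rather than the SDK's own rule.

```javascript
// Assumption: these hostnames count as loopback for local development
const LOOPBACK_HOSTS = new Set(['localhost', '127.0.0.1', '[::1]']);

// Hypothetical helper: HTTPS anywhere, or HTTP on a loopback host only.
function isSupportedOrigin(pageUrl) {
  const { protocol, hostname } = new URL(pageUrl);
  return protocol === 'https:' || (protocol === 'http:' && LOOPBACK_HOSTS.has(hostname));
}
```

In the browser, call it as `isSupportedOrigin(window.location.href)` and log a warning when it returns `false`.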

## Step 6: Add Features

Now that you have a working cobrowse session, add features:

### Annotation Tools

Enable drawing tools for the customer, the agent, or both:

```javascript
const settings = {
  allowAgentAnnotation: true,      // Agent can draw
  allowCustomerAnnotation: true    // Customer can draw
};
```

**See**: [Annotation Tools Example](examples/annotations.md)

### Data Masking

Hide sensitive fields from agents:

```javascript
const settings = {
  piiMask: {
    maskType: 'custom_input',
    maskCssSelectors: '.sensitive-field, #ssn, #credit-card',
    maskHTMLAttributes: 'data-sensitive=true'
  }
};
```

**See**: [Privacy Masking Example](examples/privacy-masking.md)

### Remote Assist

Allow the agent to scroll the customer's page:

```javascript
const settings = {
  remoteAssist: {
    enable: true,
    enableCustomerConsent: true,        // Customer must approve
    remoteAssistTypes: ['scroll_page']
  }
};
```

**See**: [Remote Assist Example](examples/remote-assist.md)
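
`ZoomCobrowseSDK.init` takes a single `settings` object, so the annotation, masking, and remote assist options need to be combined. The sketch below uses only the option names shown above; `buildSettings` and its parameters are hypothetical, and it assumes these options can be enabled together.

```javascript
// Hypothetical helper: combine the feature options into one settings object.
// Assumption: the three features can be enabled in the same session.
function buildSettings({ annotations = false, maskSelectors = [], remoteScroll = false } = {}) {
  const settings = {
    allowAgentAnnotation: annotations,
    allowCustomerAnnotation: annotations,
    // With no selectors given, fall back to masking all inputs
    piiMask: maskSelectors.length > 0
      ? { maskType: 'custom_input', maskCssSelectors: maskSelectors.join(', ') }
      : { maskType: 'all_input' }
  };

  if (remoteScroll) {
    settings.remoteAssist = {
      enable: true,
      enableCustomerConsent: true,  // Customer must approve
      remoteAssistTypes: ['scroll_page']
    };
  }
  return settings;
}
```

Defaulting to `all_input` means a forgotten selector list hides more from the agent rather than less.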

### Bring Your Own PIN (BYOP)

Use custom PIN codes instead of auto-generated ones:

1. Enable BYOP in the JWT payload:
   ```json
   {
     "enable_byop": 1,
     ...
   }
   ```

2. Provide the custom PIN when starting the session:
   ```javascript
   session.start({
     customPinCode: 'MYPIN123',
     sdkToken: token
   });
   ```

**See**: [BYOP Custom PIN Example](examples/byop-custom-pin.md)

## Next Steps

- **Learn core concepts**: [Session Lifecycle](concepts/session-lifecycle.md)
- **Explore features**: [Complete documentation index](SKILL.md)
- **Handle errors**: [Error Codes Reference](troubleshooting/error-codes.md)
- **Production checklist**: [CORS and CSP Configuration](troubleshooting/cors-csp.md)

## PIN Code Access - Bring Your Own PIN (BYOP)

The Cobrowse SDK connects agents and customers using a PIN code. In the Step 3 example, Zoom automatically generates a 6-digit PIN, which the page displays to the customer.

**Auto-generated PIN flow:**
1. Customer clicks "Start Support Session"
2. Zoom generates a 6-digit PIN
3. Customer shares the PIN with the agent
4. Agent enters the PIN to connect

**Custom PIN flow (BYOP):**
1. Your app generates a custom PIN (1-10 characters, letters and numbers)
2. Your app passes the PIN when starting the session: `session.start({ customPinCode: 'MYPIN', sdkToken })`
3. Agent enters the custom PIN to connect

**BYOP enables**:
- Integration with existing support ticket systems
- Use of case/ticket IDs as PINs
- npm integration for custom agent UI
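
Ticket IDs often contain separators, so they may need normalizing to fit the 1-10 character, letters-and-numbers format. This is a minimal sketch with a hypothetical `ticketIdToPin` helper; it assumes ASCII letters only and leaves case unchanged.

```javascript
// Hypothetical helper: derive a BYOP PIN from a ticket ID.
// Assumption: "letters" means ASCII A-Z and a-z.
function ticketIdToPin(ticketId) {
  const pin = ticketId.replace(/[^A-Za-z0-9]/g, '');

  // Reject instead of truncating, so long IDs do not collapse to the same PIN
  if (pin.length < 1 || pin.length > 10) {
    throw new RangeError('PIN must be 1-10 letters or numbers');
  }
  return pin;
}

console.log(ticketIdToPin('CASE-4821')); // prints "CASE4821"
```

Pass the result as `customPinCode` in `session.start`. Keep in mind that sequential ticket IDs are easier to guess than randomly generated PINs.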

**See**: [Bring Your Own PIN (BYOP)](examples/byop-custom-pin.md) for the complete guide.

## Resources

- **Official Docs**: https://developers.zoom.us/docs/cobrowse-sdk/
- **API Reference**: https://marketplacefront.zoom.us/sdk/cobrowse/
- **Quickstart Repo**: https://github.com/zoom/CobrowseSDK-Quickstart
- **Auth Endpoint Sample**: https://github.com/zoom/cobrowsesdk-auth-endpoint-sample
- **Dev Forum**: https://devforum.zoom.us/

## Common Questions

**Q: Can I use HTTP instead of HTTPS?**  
A: Only for loopback/local development. Production must use HTTPS.

**Q: What's the difference between SDK Key and API Key?**  
A: SDK Key is used in the CDN URL and JWT `app_key` claim. API Key is for optional REST API calls.

**Q: Can multiple agents join the same session?**  
A: Yes, up to 5 agents can join a single customer session.

**Q: Does the customer need to install anything?**  
A: No, it's pure JavaScript delivered via CDN. No plugins or extensions needed.

**Q: What happens if the customer refreshes the page?**  
A: The session will attempt to automatically reconnect within a 2-minute window.

**Q: Can I customize the agent portal UI?**  
A: Not with the iframe approach. For custom UI, use npm integration with BYOP mode.
