# Cobrowse SDK - API Reference

Initialization options, methods, and events for the Cobrowse SDK.

## Initialization

```javascript
// `config` is an object holding the options listed under Config Options
const cobrowse = new ZoomCobrowse(config);
```

### Config Options

| Option | Type | Description |
|--------|------|-------------|
| `sdkKey` | string | Your SDK Key |
| `token` | string | JSON Web Token (JWT) |
| `features.annotations` | boolean | Enable annotations |
| `masking.selectors` | string[] | CSS selectors for the elements to mask |
| `byop.enabled` | boolean | Use custom PINs (Bring Your Own PIN, BYOP) |
| `byop.pin` | string | Custom PIN value, used when `byop.enabled` is `true` |
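
A minimal sketch of a full `config` object, assuming the dotted option names (such as `masking.selectors`) map to nested objects. The `buildConfig` helper, its parameter names, the selectors, and the placeholder values are hypothetical.

```javascript
// Hypothetical helper, not part of the SDK.
// Assumption: dotted option names map to nested objects.
function buildConfig({ sdkKey, token, maskSelectors = [], customPin }) {
  const result = {
    sdkKey,
    token,
    features: { annotations: true },
    masking: { selectors: maskSelectors },
  };

  // Only turn on custom PINs when a PIN was actually supplied
  if (customPin !== undefined) {
    result.byop = { enabled: true, pin: customPin };
  }

  return result;
}

// Placeholder values for illustration only
const config = buildConfig({
  sdkKey: 'YOUR_SDK_KEY',
  token: 'YOUR_JWT',
  maskSelectors: ['input[type="password"]', '.card-number'],
  customPin: '012345',
});
```

Passing the PIN as a string, as the table specifies, preserves leading zeros.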

## Methods

### startSession()

Start a cobrowse session. Resolves with the PIN an agent uses to join and a unique session ID.

```javascript
const session = await cobrowse.startSession();
// Resolves to: { pin: string, sessionId: string }
```
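
One possible way to start a session and surface the PIN to the customer. `startAndShowPin` and the `showPin` callback are hypothetical.

```javascript
// Hypothetical helper: `showPin` is your own UI callback.
async function startAndShowPin(cobrowse, showPin) {
  const session = await cobrowse.startSession();

  // The customer shares this PIN with the agent
  showPin(session.pin);
  return session.sessionId;
}
```

For example, `await startAndShowPin(cobrowse, (pin) => console.log(pin))` logs the PIN and returns the session ID.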

### endSession()

End the current session.

```javascript
await cobrowse.endSession();
```
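
The behavior of calling `endSession()` twice is not specified here, so a cautious UI might guard against it. A minimal sketch; `createEndHandler` is a hypothetical helper.

```javascript
// Hypothetical helper: returns a function that ends the session at most once.
function createEndHandler(cobrowse) {
  let pending = null;

  return function end() {
    if (!pending) {
      pending = Promise.resolve(cobrowse.endSession());
    }
    // Repeated calls share the same promise
    return pending;
  };
}
```

Create a new handler for each session, since a handler that has run never calls `endSession()` again.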

### pause()

Pause screen sharing.

```javascript
cobrowse.pause();
```

### resume()

Resume screen sharing after a call to `pause()`.

```javascript
cobrowse.resume();
```
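
`pause()` and `resume()` can be paired to hide a sensitive step from the agent. A minimal sketch; `withSharingPaused` and `task` are hypothetical names.

```javascript
// Hypothetical helper: runs `task` while screen sharing is paused.
async function withSharingPaused(cobrowse, task) {
  cobrowse.pause();
  try {
    return await task();
  } finally {
    // Runs whether the task succeeds or throws
    cobrowse.resume();
  }
}
```

The `finally` block keeps a failed task from leaving the session paused. If sensitive content could still be on screen after a failure, clear it inside `task` or resume only on success.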

## Events

### sessionStarted

Fires when a session starts.

```javascript
cobrowse.on('sessionStarted', (session) => {
  // session.pin - PIN for agent to join
  // session.sessionId - Unique session ID
});
```

### agentJoined

Fires when an agent joins the session.

```javascript
cobrowse.on('agentJoined', (agent) => {
  // agent.name - Agent display name
  // agent.userId - Agent user ID
});
```

### agentLeft

Fires when an agent disconnects from the session.

```javascript
cobrowse.on('agentLeft', (agent) => {
  // Agent disconnected
});
```

### sessionEnded

Fires when the session ends.

```javascript
cobrowse.on('sessionEnded', () => {
  // Session terminated
});
```
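
A minimal sketch of mirroring session state from `sessionStarted` and `sessionEnded`. `trackSession` and the shape of `state` are hypothetical.

```javascript
// Hypothetical helper: keeps a local view of the current session.
function trackSession(cobrowse) {
  const state = { active: false, pin: null, sessionId: null };

  cobrowse.on('sessionStarted', (session) => {
    state.active = true;
    state.pin = session.pin;
    state.sessionId = session.sessionId;
  });

  cobrowse.on('sessionEnded', () => {
    state.active = false;
    state.pin = null;
    state.sessionId = null;
  });

  return state;
}
```

Calling `trackSession(cobrowse)` before `startSession()` ensures the listeners are registered before `sessionStarted` can fire.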

### error

Fires when the SDK reports an error.

```javascript
cobrowse.on('error', (error) => {
  // error.code - Error code
  // error.message - Error description
});
```
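
One way to act on `error.code` is a lookup table with a fallback. The valid codes are not listed here, so this sketch assumes you supply them; `routeErrors`, `handlers`, and `fallback` are hypothetical names.

```javascript
// Hypothetical helper: `handlers` is a Map from error code to handler function.
// Assumption: the Map keys match the value and type of error.code exactly.
function routeErrors(cobrowse, handlers, fallback) {
  cobrowse.on('error', (error) => {
    const handler = handlers.get(error.code);
    if (handler) {
      handler(error);
    } else {
      // Unrecognized codes are still reported instead of being dropped
      fallback(`Cobrowse error ${error.code}: ${error.message}`);
    }
  });
}
```

For example, `routeErrors(cobrowse, new Map(), console.error)` logs every error until specific handlers are added.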

## Resources

- **SDK Reference**: https://developers.zoom.us/docs/cobrowse-sdk/sdk-reference/
