# Cobrowse SDK - Authorization

JWT authentication for Cobrowse sessions.

## Overview

Customers and agents each need a JWT to authenticate. Generate these tokens server-side and sign them with your SDK Secret.

## JWT Structure

### Header

```json
{
  "alg": "HS256",
  "typ": "JWT"
}
```

### Payload

| Claim | Type | Description |
|-------|------|-------------|
| `user_id` | string | Unique user identifier |
| `app_key` | string | Your SDK Key |
| `role_type` | number | 1 = customer, 2 = agent |
| `user_name` | string | Display name |
| `iat` | number | Issue time, in seconds since the Unix epoch |
| `exp` | number | Expiration time, in seconds since the Unix epoch |
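
To show how the header and payload combine into a token, here is a minimal sketch of standard HS256 signing using only Node's built-in `crypto` module. The helper names `encodeSegment` and `signHs256` are hypothetical and not part of the Cobrowse SDK. It assumes a Node version that supports the `base64url` encoding.

```javascript
const { createHmac } = require('crypto');

// Hypothetical helper: serialize a value to JSON, then to unpadded base64url.
const encodeSegment = (value) =>
  Buffer.from(JSON.stringify(value)).toString('base64url');

// Hypothetical helper: build "<header>.<payload>.<signature>".
function signHs256(payload, secret) {
  const header = { alg: 'HS256', typ: 'JWT' };
  const signingInput = `${encodeSegment(header)}.${encodeSegment(payload)}`;

  // The signature is an HMAC-SHA256 over the first two segments.
  const signature = createHmac('sha256', secret)
    .update(signingInput)
    .digest('base64url');

  return `${signingInput}.${signature}`;
}
```

The payload is encoded, not encrypted, so anyone holding the token can read its claims. In production, a maintained JWT library is usually a safer choice than hand-rolled signing.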

### Strict Claim Names (Important)

Cobrowse token validation is strict. Use these claim names exactly:

- `user_id` (not `user_identity`)
- `app_key`
- `role_type`
- `user_name`
- `iat`
- `exp`

Avoid adding custom claims unless the Zoom docs explicitly support them for your SDK version.
If you see `Invalid token` (code `124`), check the claim names first.
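
One way to do that check is to decode the token locally and compare its claims with the names and types listed on this page. This is a debugging sketch, not Zoom's validation logic: `findClaimProblems` is a hypothetical helper, it reports any of the six listed claims that the token lacks, and it does not verify the signature.

```javascript
// Claim names and types from the payload table.
const EXPECTED_CLAIMS = {
  user_id: 'string',
  app_key: 'string',
  role_type: 'number',
  user_name: 'string',
  iat: 'number',
  exp: 'number'
};

// Hypothetical helper: returns a list of claim problems (empty if none found).
function findClaimProblems(token) {
  const segments = token.split('.');
  if (segments.length !== 3) return ['token does not have three segments'];

  // Decode the payload segment only; the signature is not checked.
  const payload = JSON.parse(
    Buffer.from(segments[1], 'base64url').toString('utf8')
  );

  const problems = [];
  for (const [name, type] of Object.entries(EXPECTED_CLAIMS)) {
    if (!Object.hasOwn(payload, name)) {
      problems.push(`missing claim: ${name}`);
    } else if (typeof payload[name] !== type) {
      problems.push(`${name} should be a ${type}`);
    }
  }
  for (const name of Object.keys(payload)) {
    if (!Object.hasOwn(EXPECTED_CLAIMS, name)) {
      problems.push(`unexpected claim: ${name}`);
    }
  }
  return problems;
}
```

For example, a token that uses `user_identity` in place of `user_id` yields both `missing claim: user_id` and `unexpected claim: user_identity`.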

## Role Types

| Role | `role_type` value | Description |
|------|-------|-------------|
| Customer | 1 | User sharing their browser |
| Agent | 2 | Support staff viewing the session |
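
A small lookup can keep these numeric values out of the rest of your code. In this sketch, `ROLE_TYPES`, `roleTypeFor`, and the lowercase role names are illustrative assumptions, not SDK exports.

```javascript
// Hypothetical mapping from application role names to `role_type` values.
const ROLE_TYPES = Object.freeze({ customer: 1, agent: 2 });

// Hypothetical helper: throws on an unknown role instead of returning undefined.
function roleTypeFor(role) {
  if (!Object.hasOwn(ROLE_TYPES, role)) {
    throw new RangeError(`Unknown Cobrowse role: ${role}`);
  }
  return ROLE_TYPES[role];
}
```

Throwing matters here because `JSON.stringify` drops properties whose value is `undefined`, so a mistyped role could otherwise produce a token with no `role_type` claim.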

## Customer Token Example

```javascript
const customerPayload = {
  user_id: "customer_123",
  app_key: "YOUR_SDK_KEY",
  role_type: 1,
  user_name: "John Customer",
  iat: Math.floor(Date.now() / 1000),
  exp: Math.floor(Date.now() / 1000) + 3600
};

const token = jwt.sign(customerPayload, SDK_SECRET, { algorithm: 'HS256' });
```

## Agent Token Example

```javascript
const agentPayload = {
  user_id: "agent_456",
  app_key: "YOUR_SDK_KEY",
  role_type: 2,
  user_name: "Support Agent",
  iat: Math.floor(Date.now() / 1000),
  exp: Math.floor(Date.now() / 1000) + 3600
};

const token = jwt.sign(agentPayload, SDK_SECRET, { algorithm: 'HS256' });
```

## Security

- Generate tokens server-side only
- Never expose the SDK Secret in client code
- Keep expiration times bounded (the customer and agent examples use one hour)
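
These rules can be sketched as a request handler for Node's `http` server that keeps the secret on the server and returns only the signed token. `createTokenHandler`, `getSessionUser`, and the user fields (`id`, `name`, `isAgent`) are hypothetical stand-ins for your own authentication layer. `sign` is assumed to have the same signature as `jwt.sign` in the token examples.

```javascript
const TOKEN_TTL_SECONDS = 3600; // same one-hour lifetime as the token examples

// Hypothetical factory. `getSessionUser(req)` is assumed to be synchronous and
// to return { id, name, isAgent } for a logged-in user, or null otherwise.
function createTokenHandler({ sign, getSessionUser, sdkKey, sdkSecret }) {
  if (!sdkKey || !sdkSecret) {
    throw new Error('SDK Key and SDK Secret are required');
  }

  return (req, res) => {
    const user = getSessionUser(req);
    if (!user) {
      res.writeHead(401);
      res.end();
      return;
    }

    const now = Math.floor(Date.now() / 1000);
    const payload = {
      user_id: user.id,
      app_key: sdkKey,
      role_type: user.isAgent ? 2 : 1, // decided by the server-side session
      user_name: user.name,
      iat: now,
      exp: now + TOKEN_TTL_SECONDS
    };
    const token = sign(payload, sdkSecret, { algorithm: 'HS256' });

    // Send only the token, and ask caches not to store it.
    res.writeHead(200, {
      'Content-Type': 'application/json',
      'Cache-Control': 'no-store'
    });
    res.end(JSON.stringify({ token }));
  };
}
```

The returned function can be passed to `http.createServer`. Deriving `role_type` from the session rather than from request parameters keeps a customer from asking for an agent token.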

## Resources

- **Auth docs**: https://developers.zoom.us/docs/cobrowse-sdk/authorize/
