# Zoom Cobrowse SDK Environment Variables

## Standard `.env` keys

| Variable | Required | Used for | Where to find |
| --- | --- | --- | --- |
| `ZOOM_SDK_KEY` | Yes | SDK identity | Zoom Marketplace -> Cobrowse/Contact Center SDK app -> App Credentials |
| `ZOOM_SDK_SECRET` | Yes | SDK auth signing | Zoom Marketplace -> Cobrowse/Contact Center SDK app -> App Credentials |
| `COBROWSE_BASE_URL` | Optional | Regional/tenant SDK endpoint override | Cobrowse SDK documentation or tenant provisioning details |
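
The required/optional split in the table can be enforced once at server startup. This is a minimal sketch: the variable names come from the table, while `loadCobrowseConfig`, `CobrowseConfig`, and its field names are hypothetical and not part of the Zoom SDK.

```typescript
// Same shape as Node's process.env, passed in so the function is easy to test.
type Env = Record<string, string | undefined>;

// Hypothetical config shape; field names are illustrative only.
interface CobrowseConfig {
  sdkKey: string;
  sdkSecret: string;
  baseUrl?: string;
}

// Hypothetical helper: throws if a required key is unset or blank.
function loadCobrowseConfig(env: Env): CobrowseConfig {
  const required = ["ZOOM_SDK_KEY", "ZOOM_SDK_SECRET"];
  const missing = required.filter((name) => !env[name]?.trim());
  if (missing.length > 0) {
    // Report variable names only, never their values.
    throw new Error(`Missing required environment variables: ${missing.join(", ")}`);
  }

  return {
    sdkKey: env["ZOOM_SDK_KEY"]!.trim(),
    sdkSecret: env["ZOOM_SDK_SECRET"]!.trim(),
    // Optional override: a blank value is treated as "not set".
    baseUrl: env["COBROWSE_BASE_URL"]?.trim() || undefined,
  };
}
```

On a Node.js server, this could be called as `loadCobrowseConfig(process.env)` so that a missing credential fails at boot instead of on the first request.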

## Runtime-only values

- `ZOOM_COBROWSE_SESSION_TOKEN`

If your implementation mints short-lived tokens, keep them only in memory or a cache; do not persist them to `.env` files.
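
One way to hold such tokens is a small in-process cache that drops entries near expiry. This is a sketch under stated assumptions: `SessionTokenCache`, keying by session ID, and the 30-second safety margin are all hypothetical, and the token lifetime is whatever your minting code assigns.

```typescript
interface CachedToken {
  token: string;
  expiresAtMs: number;
}

// Hypothetical in-memory cache; nothing is written to disk or the environment.
class SessionTokenCache {
  // Assumed margin: treat a token as expired 30 seconds early.
  private static readonly MARGIN_MS = 30_000;
  private readonly entries = new Map<string, CachedToken>();
  private readonly now: () => number;

  // The clock is injectable so expiry can be tested without waiting.
  constructor(now: () => number = () => Date.now()) {
    this.now = now;
  }

  // Store a token together with its absolute expiry time.
  set(sessionId: string, token: string, ttlSeconds: number): void {
    this.entries.set(sessionId, {
      token,
      expiresAtMs: this.now() + ttlSeconds * 1000,
    });
  }

  // Return a still-valid token, or undefined if it is absent or near expiry.
  get(sessionId: string): string | undefined {
    const entry = this.entries.get(sessionId);
    if (!entry) return undefined;
    if (this.now() >= entry.expiresAtMs - SessionTokenCache.MARGIN_MS) {
      this.entries.delete(sessionId); // evict lazily on read
      return undefined;
    }
    return entry.token;
  }
}
```

When `get` returns `undefined`, the caller mints a fresh token and stores it with `set`. The cache is lost on restart, which is acceptable for tokens that can be re-minted.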

## Notes

- Keep `ZOOM_SDK_SECRET` server-side; never expose it to browser code.
- Some samples use aliases (`SDK_KEY`, `SDK_SECRET`); normalize them to `ZOOM_SDK_KEY` and `ZOOM_SDK_SECRET` internally.
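
Alias normalization can be a single pass that copies each alias onto its standard key. In this minimal sketch, `normalizeZoomEnv` is a hypothetical helper, and letting the `ZOOM_`-prefixed key win when both are set is an assumed precedence rule.

```typescript
type EnvMap = Record<string, string | undefined>;

// [standard key, alias seen in some samples]
const ALIASES: Array<[string, string]> = [
  ["ZOOM_SDK_KEY", "SDK_KEY"],
  ["ZOOM_SDK_SECRET", "SDK_SECRET"],
];

// Hypothetical helper: returns a copy with standard keys filled from aliases.
function normalizeZoomEnv(env: EnvMap): EnvMap {
  const normalized: EnvMap = { ...env }; // leave the input unmodified
  for (const [standard, alias] of ALIASES) {
    // Assumed precedence: a non-empty standard key is never overwritten.
    if (!normalized[standard] && env[alias]) {
      normalized[standard] = env[alias];
    }
  }
  return normalized;
}
```

Running this once at startup lets the rest of the server read only the standard names.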
