# Error Codes

To troubleshoot a specific error code, consult the official Cobrowse docs and API behavior notes:

- [Get Started (official)](get-started-official.md)
- [API (official)](api-official.md)
