# Cobrowse SDK - Features

Annotations, privacy masking, Bring Your Own PIN (BYOP), and session control.

## Overview

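The Cobrowse SDK includes features for privacy (masking), collaboration (annotations), and customization (custom PINs). Most are enabled through the options passed to the `ZoomCobrowse` constructor.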

## Annotations

Agents can draw and highlight on the shared screen.

### Enable Annotations

```javascript
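// Assumes the SDK is loaded and your app defines SDK_KEY and token
const cobrowse = new ZoomCobrowse({
  sdkKey: SDK_KEY,
  token: token,
  features: {
    annotations: true // let agents draw and highlight on the shared screen
  }
});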
```

### Annotation Tools

| Tool | Description |
|------|-------------|
| Pointer | Highlight the cursor position |
| Draw | Draw freehand |
| Highlight | Add a transparent highlight |
| Arrow | Point to elements |

## Privacy Masking

Hide sensitive information from agents, either by tagging individual elements or by listing CSS selectors.

### Mask Elements

```html
<!-- Add the data-cobrowse-mask attribute to each sensitive element -->
<input type="text" data-cobrowse-mask="true" placeholder="SSN" />
<input type="password" data-cobrowse-mask="true" />
<div data-cobrowse-mask="true">Sensitive content</div>
```

### Mask by CSS Selector

```javascript
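// Assumes the SDK is loaded and your app defines SDK_KEY and token
const cobrowse = new ZoomCobrowse({
  sdkKey: SDK_KEY,
  token: token,
  masking: {
    selectors: [
      '.sensitive-data',    // by class
      '#credit-card-field', // by id
      '[data-private]'      // by attribute
    ]
  }
});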
```
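
When several pages contribute their own selectors, it can help to merge them into a single `masking` option. A minimal sketch follows; `buildMasking`, the list names, and the `#ssn` selector are hypothetical, and only the `{ selectors: [...] }` shape comes from the config above.

```javascript
// Hypothetical helper (not an SDK function): merge selector lists
// into the { selectors } object used by the masking option.
function buildMasking(...selectorLists) {
  const selectors = new Set(); // keeps insertion order, drops duplicates
  for (const raw of selectorLists.flat()) {
    const selector = raw.trim();
    // Fail loudly: a blank entry usually means a field was left unmasked
    if (selector === '') {
      throw new Error('Empty masking selector');
    }
    selectors.add(selector);
  }
  return { selectors: [...selectors] };
}

// Hypothetical app-wide and page-specific lists
const appSelectors = ['.sensitive-data', '[data-private]'];
const checkoutSelectors = ['#credit-card-field', '#ssn', '[data-private]'];

const masking = buildMasking(appSelectors, checkoutSelectors);
```

Pass the result as the `masking` option when constructing `ZoomCobrowse`.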

## Bring Your Own PIN (BYOP)

Use PINs from your own system instead of Zoom-generated PINs.

```javascript
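// Assumes the SDK is loaded and your app defines SDK_KEY and token
const cobrowse = new ZoomCobrowse({
  sdkKey: SDK_KEY,
  token: token,
  byop: {
    enabled: true,
    pin: 'YOUR_CUSTOM_PIN' // placeholder: replace with a PIN from your system
  }
});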
```
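
One way to produce the value for `pin` is to generate it on your backend with a cryptographic random source. This Node.js sketch uses a hypothetical `generatePin` helper that builds a six-digit numeric PIN; check the features docs for the formats the SDK actually accepts.

```javascript
const { randomInt } = require('crypto');

// Hypothetical helper (not an SDK function): build a random numeric PIN.
function generatePin(length = 6) {
  let pin = '';
  for (let i = 0; i < length; i += 1) {
    pin += randomInt(0, 10); // uniform digit from 0 to 9 (upper bound excluded)
  }
  return pin; // a string, so leading zeros are preserved
}

// Same shape as the byop option above
const byop = { enabled: true, pin: generatePin() };
```

`crypto.randomInt` is used instead of `Math.random` because the latter is not cryptographically secure. The sketch does not check for collisions with PINs that are already in use.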

## Session Control

### End Session

```javascript
cobrowse.endSession(); // end the current cobrowse session
```

### Pause/Resume

```javascript
cobrowse.pause();
cobrowse.resume();
```
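
A paused session needs a matching `resume()` even when the work in between fails. A minimal sketch, using a hypothetical `withPaused` wrapper and assuming that `pause()` stops sharing with the agent until `resume()` is called:

```javascript
// Hypothetical helper (not an SDK function): run a task while paused.
// Assumption: pause() stops sharing until resume() is called.
async function withPaused(cobrowse, task) {
  await cobrowse.pause(); // await works whether or not a promise is returned
  try {
    return await task();
  } finally {
    await cobrowse.resume(); // runs on success and on error
  }
}
```

For example, `await withPaused(cobrowse, () => collectPayment())` wraps a hypothetical `collectPayment` step, and any error it throws still reaches the caller after the session resumes.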

### Events

```javascript
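// The session has started; the payload includes the PIN
cobrowse.on('sessionStarted', (session) => {
  console.log('Session started:', session.pin);
});

// An agent has joined; the payload includes the agent's name
cobrowse.on('agentJoined', (agent) => {
  console.log('Agent joined:', agent.name);
});

// The session has ended
cobrowse.on('sessionEnded', () => {
  console.log('Session ended');
});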
```
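
These three events are enough to drive a simple status indicator. The sketch below folds them into one state object; `trackSession`, the `onChange` callback, and the status names are hypothetical, while the event names and payload fields come from the handlers above.

```javascript
// Hypothetical helper (not an SDK function): derive UI state from events.
// The status values 'idle', 'waiting', 'active', and 'ended' are made up here.
function trackSession(cobrowse, onChange = () => {}) {
  const state = { status: 'idle', pin: null, agents: [] };

  // Apply a change, then hand the caller a copy of the new state
  const update = (changes) => {
    Object.assign(state, changes);
    onChange({ ...state, agents: [...state.agents] });
  };

  cobrowse.on('sessionStarted', (session) => {
    update({ status: 'waiting', pin: session.pin, agents: [] });
  });

  cobrowse.on('agentJoined', (agent) => {
    update({ status: 'active', agents: [...state.agents, agent.name] });
  });

  cobrowse.on('sessionEnded', () => {
    update({ status: 'ended', pin: null, agents: [] }); // drop the stale PIN
  });

  return state;
}
```

Register it right after constructing `cobrowse`, for example `trackSession(cobrowse, (state) => console.log(state.status))`, so that no early event is missed.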

## Resources

- **Features docs**: https://developers.zoom.us/docs/cobrowse-sdk/add-features/
