# Cobrowse SDK - Get Started

Set up collaborative browsing on your website.

## Overview

This guide walks through integrating the Cobrowse SDK for customer-initiated sessions: the customer starts a session on your site and receives a PIN, and an agent uses that PIN to join.

## Prerequisites

1. SDK Universal Credit on your Zoom account
2. SDK Key and SDK Secret (see Step 1)
3. A token server that generates JWTs (see Step 2)

## Step 1: Get SDK Credentials

1. In Zoom Workplace, go to **Advanced** → **Zoom CPaaS** → **Manage**
2. Click **Build App**
3. Locate **SDK Key** and **SDK Secret**
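
Once you have the credentials, your server needs to load them without hard-coding the secret. A minimal sketch, assuming Node.js and environment variables: the names `ZOOM_SDK_KEY` and `ZOOM_SDK_SECRET` and the `loadCredentials` helper are hypothetical, not something the SDK requires.

```javascript
// Hypothetical helper: reads the SDK credentials from environment variables.
// Assumption: ZOOM_SDK_KEY and ZOOM_SDK_SECRET are names you choose yourself.
function loadCredentials(env = process.env) {
  const required = ['ZOOM_SDK_KEY', 'ZOOM_SDK_SECRET'];

  // Treat unset and empty values as missing
  const missing = required.filter((name) => !env[name]);
  if (missing.length > 0) {
    throw new Error(`Missing environment variables: ${missing.join(', ')}`);
  }

  return { sdkKey: env.ZOOM_SDK_KEY, sdkSecret: env.ZOOM_SDK_SECRET };
}
```

Calling `loadCredentials()` once at startup makes a misconfigured server fail immediately instead of on the first token request.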

## Step 2: Set Up Token Server

Generate JWTs on your server so the SDK Secret never reaches the browser. Set `role_type` to `1` for customers and `2` for agents.

```javascript
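const jwt = require('jsonwebtoken');

// Assumption: credentials live in environment variables (hypothetical names)
const SDK_KEY = process.env.ZOOM_SDK_KEY;
const SDK_SECRET = process.env.ZOOM_SDK_SECRET;

function generateCobrowseToken(userId, userName, roleType) {
  const iat = Math.floor(Date.now() / 1000); // issued-at time, in seconds since the epoch
  const exp = iat + 3600; // expires 1 hour after issue

  const payload = {
    user_id: userId,
    app_key: SDK_KEY,
    role_type: roleType,  // 1 = customer, 2 = agent
    user_name: userName,
    iat: iat,
    exp: exp
  };

  // Sign with the SDK Secret using HMAC-SHA256
  return jwt.sign(payload, SDK_SECRET, { algorithm: 'HS256' });
}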
```
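
The customer page in Step 3 calls `/api/cobrowse-token` and expects a JSON body with a `jwt` field. One way to serve that route is sketched here, assuming Node.js. To stay dependency-free, it signs the HS256 token with the built-in `crypto` module instead of `jsonwebtoken`. The helpers `signHs256`, `createTokenHandler`, `createTokenServer`, and `getUser` are hypothetical; `getUser` stands in for your own authentication.

```javascript
const crypto = require('node:crypto');
const http = require('node:http');

// Hypothetical helper: builds header.payload.signature for an HS256 JWT
function signHs256(payload, secret) {
  const encode = (obj) => Buffer.from(JSON.stringify(obj)).toString('base64url');
  const signingInput = `${encode({ alg: 'HS256', typ: 'JWT' })}.${encode(payload)}`;
  const signature = crypto
    .createHmac('sha256', secret)
    .update(signingInput)
    .digest('base64url');
  return `${signingInput}.${signature}`;
}

// Assumption: getUser(req) returns { id, name } for a signed-in user, or null
function createTokenHandler({ sdkKey, sdkSecret, getUser }) {
  return (req, res) => {
    const send = (status, body) => {
      res.writeHead(status, {
        'Content-Type': 'application/json',
        'Cache-Control': 'no-store' // keep tokens out of HTTP caches
      });
      res.end(JSON.stringify(body));
    };

    if (req.method !== 'GET' || req.url !== '/api/cobrowse-token') {
      return send(404, { error: 'not found' });
    }

    const user = getUser(req);
    if (!user) {
      return send(401, { error: 'unauthorized' });
    }

    const iat = Math.floor(Date.now() / 1000);
    const payload = {
      user_id: user.id,
      app_key: sdkKey,
      role_type: 1, // fixed to customer; never read from the request
      user_name: user.name,
      iat: iat,
      exp: iat + 3600
    };
    return send(200, { jwt: signHs256(payload, sdkSecret) });
  };
}

// Hypothetical wrapper: returns a server that is not yet listening
function createTokenServer(options) {
  return http.createServer(createTokenHandler(options));
}
```

Start it with `createTokenServer({ sdkKey, sdkSecret, getUser }).listen(3000)` (the port is arbitrary). Fixing `role_type` on the server prevents a customer from requesting an agent token.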

## Step 3: Integrate Customer SDK

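Add the SDK script and a start button to your customer-facing page, replacing `YOUR_SDK_KEY` with the SDK Key from Step 1: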

```html
<script src="https://cobrowse.zoom.us/sdk.js"></script>

<script>
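async function startCobrowse() {
  try {
    // Get a customer token from your server
    const response = await fetch('/api/cobrowse-token');
    if (!response.ok) {
      throw new Error(`Token request failed: ${response.status}`);
    }
    const token = await response.json();

    const cobrowse = new ZoomCobrowse({
      sdkKey: 'YOUR_SDK_KEY',
      token: token.jwt
    });

    const session = await cobrowse.startSession();

    // Display the PIN so the customer can share it with the agent
    alert(`Your session PIN: ${session.pin}`);
  } catch (error) {
    console.error('Could not start the cobrowse session:', error);
  }
}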
</script>

<button onclick="startCobrowse()">Start Support Session</button>
```

## Step 4: Set Up Agent View

Agents join through an iframe. Replace `{PIN}` with the session PIN the customer received in Step 3:

```html
<iframe
  src="https://cobrowse.zoom.us/agent?pin={PIN}"
  allow="camera; microphone"
></iframe>
```
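
In practice the agent enters the PIN at runtime, so the iframe is usually created from script. A minimal sketch using the same URL and `allow` value as the markup above; `buildAgentUrl`, `mountAgentView`, and the iframe title are hypothetical, and no PIN format is assumed beyond being non-empty.

```javascript
const AGENT_BASE_URL = 'https://cobrowse.zoom.us/agent';

// Hypothetical helper: fills in the pin query parameter
function buildAgentUrl(pin) {
  const trimmed = String(pin).trim();
  if (trimmed === '') {
    throw new Error('PIN is required');
  }

  const url = new URL(AGENT_BASE_URL);
  url.searchParams.set('pin', trimmed); // encodes any special characters
  return url.toString();
}

// Hypothetical helper: replaces the container's contents with the agent iframe
function mountAgentView(container, pin) {
  const iframe = container.ownerDocument.createElement('iframe');
  iframe.setAttribute('src', buildAgentUrl(pin));
  iframe.setAttribute('allow', 'camera; microphone');
  iframe.setAttribute('title', 'Cobrowse agent view'); // assumed label for screen readers
  container.replaceChildren(iframe);
  return iframe;
}
```

For example, `mountAgentView(document.getElementById('agent-view'), pinInput.value)`, where `agent-view` and `pinInput` are placeholders for your own elements. Setting the parameter through `URL.searchParams` stops typed input from injecting extra query parameters.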

## Next Steps

- Configure [privacy masking](features.md#masking)
- Set up [annotations](features.md#annotations)
- Implement [Bring Your Own PIN](features.md#byop)

## Resources

- **Cobrowse docs**: https://developers.zoom.us/docs/cobrowse-sdk/get-started/
