# Session Events Reference

For session event names and payload behavior, see the official Cobrowse API documentation:

- [API (official)](api-official.md)
