# Settings Reference

Initialization and runtime settings for the Cobrowse SDK are documented in the following official references:

- [Features (official)](features-official.md)
- [API (official)](api-official.md)
