# Browser Compatibility

Validate cobrowse sessions in every browser in your supported matrix, and test the privacy and cookie restrictions that may affect those sessions.
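
One way to test those constraints is a small preflight probe that you run in each browser you support. This is a minimal sketch, assuming that blocked cookies or blocked Web Storage are among the constraints worth checking. All names here (`probeEnvironment`, `canWriteCookie`, `canUseStorage`, `compat_probe`) are hypothetical and are not part of the Cobrowse SDK, and the sketch does not claim which storage mechanisms the SDK actually uses.

```typescript
// Hypothetical preflight probe; not part of the Cobrowse SDK.
// Assumption: cookie and Web Storage access are the constraints under test.

// Minimal shapes satisfied by `document` and `window.localStorage`.
interface CookieJar {
  cookie: string;
}
interface KeyValueStorage {
  setItem(key: string, value: string): void;
  getItem(key: string): string | null;
  removeItem(key: string): void;
}
interface ProbeResult {
  cookies: boolean;
  storage: boolean;
}

const PROBE_KEY = "compat_probe"; // hypothetical throwaway key

// Writes a cookie, reads it back, then expires it. "SameSite=None; Secure"
// is what a cross-site iframe needs, so run this probe over HTTPS.
function canWriteCookie(jar: CookieJar): boolean {
  const attrs = "path=/; SameSite=None; Secure";
  try {
    jar.cookie = `${PROBE_KEY}=1; ${attrs}`;
    const ok = jar.cookie.split("; ").indexOf(`${PROBE_KEY}=1`) !== -1;
    jar.cookie = `${PROBE_KEY}=; max-age=0; ${attrs}`;
    return ok;
  } catch {
    return false; // e.g. a sandboxed frame where cookie access throws
  }
}

// Takes a getter because reading `window.localStorage` can itself throw.
function canUseStorage(getStorage: () => KeyValueStorage): boolean {
  try {
    const storage = getStorage();
    storage.setItem(PROBE_KEY, "1");
    const ok = storage.getItem(PROBE_KEY) === "1";
    storage.removeItem(PROBE_KEY);
    return ok;
  } catch {
    return false; // access denied or quota exceeded
  }
}

function probeEnvironment(
  jar: CookieJar,
  getStorage: () => KeyValueStorage
): ProbeResult {
  return { cookies: canWriteCookie(jar), storage: canUseStorage(getStorage) };
}
```

In a browser, call `probeEnvironment(document, () => window.localStorage)` and record the result per browser and privacy mode. If your integration runs inside a cross-site iframe, run the probe there as well, since browsers can apply stricter rules to embedded frames than to the top-level page.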

See:
- [Features (official)](../references/features-official.md)
- [Get Started](../get-started.md)
