# Common Issues

Quick diagnostics for Zoom CoBrowse SDK issues.

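- Ensure the SDK script or package is loaded before your code calls it.
- Verify that the server generates a JWT for the correct role (customer or agent).
- Check token expiry, and check for clock skew on the server that signs the token.
- Confirm that the session PIN the customer sees is the one the agent enters.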
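
For the expiry and clock skew check, here is a minimal Node.js sketch that decodes a JWT and inspects the standard `iat` and `exp` claims (seconds since the Unix epoch). The helper name `diagnoseJwtTiming` and the 60-second tolerance are assumptions for illustration, not SDK values.

```javascript
// Hypothetical helper: decodes a JWT WITHOUT verifying its signature.
// Use it for debugging only, never for authorization.
function diagnoseJwtTiming(token, nowSec = Math.floor(Date.now() / 1000)) {
  const toleranceSec = 60; // assumption: allowed clock drift
  const parts = token.split(".");
  if (parts.length !== 3) return ["malformed token: expected 3 segments"];

  const json = Buffer.from(parts[1], "base64url").toString("utf8");
  const payload = JSON.parse(json);
  const problems = [];

  if (typeof payload.exp !== "number") {
    problems.push("missing exp claim");
  } else if (payload.exp > 1e11) {
    // Heuristic: a value this large is almost certainly milliseconds.
    problems.push("exp looks like milliseconds, expected seconds");
  } else if (payload.exp <= nowSec) {
    problems.push(`expired ${nowSec - payload.exp}s ago`);
  }

  // An issue time in the future suggests the signing clock runs ahead.
  if (typeof payload.iat === "number" && payload.iat > nowSec + toleranceSec) {
    problems.push(`iat is ${payload.iat - nowSec}s in the future`);
  }
  return problems;
}
```

An empty array only means the timing claims look sane from the machine running the check; the signature and role can still be wrong.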

## Docs Links / 404s

**Symptom**: Official doc links you found are stale or return 404.

**Fix**:
- Prefer the curated references under `references/` (these are meant to stay stable even if external URLs drift).
- If you need working code, start from the official sample repos referenced by the skill, then adapt them to your stack.

## Confusing "Who Creates the Session?"

**Symptom**: You built an "agent creates session" endpoint, but it appears to be the customer flow that starts the share and generates the PIN.

**Fix**:
- Treat **customer start/share** as the action that creates the shareable context (PIN/session), then the **agent joins** using that PIN/session info.
- Keep your server responsibilities narrow: token minting, optional auditing, and routing; avoid inventing "session creation" semantics that the SDK already owns.
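
A sketch of that narrow server role in Node.js: mint a token, record an audit entry, and return no PIN or session. The function names are placeholders. The token is signed with HS256, carries the `app_key`, `role_type` (1 = customer, 2 = agent), `user_id`, `user_name`, `iat` and `exp` claims, and has a 2-hour lifetime.

```javascript
const { createHmac } = require("node:crypto");

const encode = (obj) => Buffer.from(JSON.stringify(obj)).toString("base64url");

const ROLE_TYPES = { customer: 1, agent: 2 };

// Hypothetical helper.
function mintToken(user, sdkKey, secret, nowSec) {
  const header = encode({ alg: "HS256", typ: "JWT" });
  const payload = encode({
    app_key: sdkKey,
    role_type: ROLE_TYPES[user.role],
    user_id: user.id,
    user_name: user.name,
    iat: nowSec,
    exp: nowSec + 60 * 60 * 2,
  });
  const signature = createHmac("sha256", secret)
    .update(`${header}.${payload}`)
    .digest("base64url");
  return `${header}.${payload}.${signature}`;
}

// Hypothetical handler. `user` must come from your own authentication layer,
// so that a caller cannot simply ask for the agent role.
function handleTokenRequest(user, sdkKey, secret, auditLog) {
  if (user.role !== "customer" && user.role !== "agent") {
    throw new Error(`unknown role: ${user.role}`);
  }
  const nowSec = Math.floor(Date.now() / 1000);
  auditLog.push({ userId: user.id, role: user.role, at: nowSec }); // optional auditing
  // Only a token is returned: the PIN comes from the customer's start/share.
  return { token: mintToken(user, sdkKey, secret, nowSec) };
}
```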

## Two PIN Values (Most Common Integration Mistake)

**Symptom**: The UI shows one PIN from the backend/session record and a different PIN from the SDK event, and the agent gets `Pin not found` or `Cobrowse code not found`.

**Fix**:
- Treat the PIN delivered by `session.on("pincode_updated")` as the **authoritative support PIN** for agent entry.
- Display exactly one primary PIN in the UI (label it clearly as "Support PIN").
- Do not surface provisional or debug PINs to users.
- When opening the agent page with `?pin=...`, use a freshly generated link; a bookmarked link can carry a stale PIN.
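
A minimal sketch of deriving both the displayed PIN and the agent link from that one event. The helper `bindSupportPin`, the `render` callback, and the `payload.pincode` field name are assumptions; log the event once to confirm the payload shape in your SDK version.

```javascript
// Hypothetical helper: the SDK event is the only input for the visible PIN.
function bindSupportPin(session, agentPageUrl, render) {
  session.on("pincode_updated", (payload) => {
    const pin = payload.pincode; // assumption: verify this field name

    // Rebuild the link on every update; set() replaces any older pin value.
    const url = new URL(agentPageUrl);
    url.searchParams.set("pin", pin);

    // render() is expected to overwrite the previous PIN, not append to it.
    render({ label: "Support PIN", pin, agentLink: url.toString() });
  });
}
```

The helper takes no backend PIN at all, so a provisional value cannot reach the UI through this path.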

## Agent Desk Error `30308` (Pincode is not found)

**Symptom**: The Zoom-hosted agent desk shows:
- `Cobrowse code not found`
- error code `30308`

**Fix**:
- Ensure the customer session is active and not expired before the agent joins.
- Use the latest PIN emitted by `pincode_updated`.
- If your app keeps the session/PIN mapping in memory, a restart loses it: persist the mapping, or avoid strict local PIN gating for desk launch.
- Have the agent enter a fresh PIN from a newly started customer session.
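
One way to relax local gating, as a sketch: block the desk launch only when your own record says the session has expired, and let PINs you have no record of pass through. The helper `checkDeskLaunch`, the `Map`-like `store`, and the `expiresAt` field are hypothetical.

```javascript
// Hypothetical soft gate. Assumption: store maps PIN -> { expiresAt } (epoch ms).
function checkDeskLaunch(pin, store, nowMs = Date.now()) {
  const record = store.get(pin);

  // No record may only mean local state was lost in a restart, so do not block.
  if (!record) return { allow: true, note: "PIN unknown locally" };

  // A known, expired record is a reason to ask for a fresh PIN.
  if (record.expiresAt <= nowMs) {
    return { allow: false, note: "session expired, ask for a fresh PIN" };
  }
  return { allow: true, note: "PIN known and active" };
}
```

The trade-off is that a mistyped PIN also passes this check, so the agent only learns about it from the desk itself.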

## Plain HTML / Express Integration Friction

**Symptom**: Quickstarts assume Vite or a similar build pipeline, and your plain HTML/Express adaptation breaks.

**Fix**:
- Load the SDK exactly as the official snippet expects (script order matters).
- Avoid bundler-only patterns in plain HTML (ESM imports, `import.meta`, etc.) unless you add a bundler.
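
To catch script-order mistakes early, a small guard at the top of your own classic script can fail with a clear message. This sketch assumes the official snippet exposes a global; `requireGlobal` is a hypothetical helper and `SDK_GLOBAL_NAME` is a placeholder for whatever name the snippet defines.

```javascript
// Hypothetical helper: plain script, no ESM imports and no bundler required.
function requireGlobal(name, scope = globalThis) {
  const value = scope[name];
  if (value === undefined) {
    throw new Error(`${name} is not defined: load the SDK snippet before this script`);
  }
  return value;
}

// Usage (assumption: replace the placeholder with the real global name):
// const sdk = requireGlobal("SDK_GLOBAL_NAME");
```

If the snippet loads the SDK asynchronously, call the guard from whatever readiness hook the snippet documents instead of at the top level.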

See:
- [Get Started](../get-started.md)
- [Get Started (official)](../references/get-started-official.md)
