# CORS and CSP

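For browser integrations, check the following:

- allow the required Zoom domains in your Content Security Policy (CSP),
- make sure nothing blocks the origins that serve the SDK and its scripts,
- verify that iframe embedding is permitted and that cross-origin (CORS) restrictions do not block requests.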
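
The CSP part of this checklist can be sketched as a small audit that parses a policy header and reports origins it does not list. This is a minimal sketch: the `example.com` origins, their grouping by directive, and the helpers `parseCsp` and `findCspGaps` are hypothetical, so substitute the domains from Zoom's documentation.

```typescript
type SourceMap = Record<string, string[]>;

// ASSUMPTION: placeholder origins, not real Zoom domains.
const REQUIRED_ORIGINS: SourceMap = {
  "script-src": ["https://sdk.example.com"],
  "connect-src": ["https://api.example.com", "wss://rt.example.com"],
  "frame-src": ["https://agent.example.com"],
};

// Directives the browser consults, in order, when the first one is absent.
const FALLBACKS: SourceMap = {
  "script-src": ["script-src", "default-src"],
  "connect-src": ["connect-src", "default-src"],
  "frame-src": ["frame-src", "child-src", "default-src"],
};

// Hypothetical helper: split a policy string into directive -> sources.
function parseCsp(header: string): SourceMap {
  const parsed: SourceMap = {};
  for (const part of header.split(";")) {
    const [directive, ...sources] = part.trim().split(/\s+/);
    if (!directive) continue;
    const key = directive.toLowerCase();
    // Browsers keep the first occurrence and ignore duplicate directives.
    if (!(key in parsed)) parsed[key] = sources;
  }
  return parsed;
}

// Hypothetical helper: list required origins the policy does not name.
// Matching is exact, so an origin covered only by a wildcard or scheme
// source (such as https:) is still reported.
function findCspGaps(header: string, required: SourceMap): string[] {
  const parsed = parseCsp(header);
  const gaps: string[] = [];
  for (const directive of Object.keys(required)) {
    const chain = FALLBACKS[directive] || [directive];
    const effective = chain.filter((d) => d in parsed)[0];
    // No applicable directive means this resource type is unrestricted.
    if (effective === undefined) continue;
    for (const origin of required[directive]) {
      if (parsed[effective].indexOf(origin) === -1) {
        gaps.push(`${directive}: ${origin}`);
      }
    }
  }
  return gaps;
}

const samplePolicy =
  "default-src 'self'; script-src 'self' https://sdk.example.com; " +
  "connect-src 'self' https://api.example.com";

console.log(findCspGaps(samplePolicy, REQUIRED_ORIGINS).join("\n"));
// connect-src: wss://rt.example.com
// frame-src: https://agent.example.com
```

The audit covers only your page's own policy. `frame-src` controls which origins your page may embed, while `frame-ancestors` on the embedded page controls who may embed it. CORS headers come from the responding server, so editing your CSP does not fix a CORS error.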

See:
- [Get Started](../get-started.md)
- [Get Started (official)](../references/get-started-official.md)
