# Error Codes Troubleshooting

Use the official API guidance together with your startup diagnostics to match each error code to the behavior you observe.
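
One way to do this mapping is to record which startup step failed alongside the raw code, then look the code up in a table you fill in from the Error Codes Reference. The minimal sketch below assumes you can capture a step name, a code, and a message at the point of failure. `StartupError`, `describeError`, `knownCodes`, the `"init"` step, and `EXAMPLE_CODE` are hypothetical names for illustration, not Cobrowse SDK APIs or real error codes.

```typescript
// Hypothetical shape for a captured startup failure (not an SDK type).
interface StartupError {
  step: string; // which startup step was running when it failed
  code: string | number; // the raw code, kept exactly as reported
  message: string; // the raw message, kept exactly as reported
}

// Hypothetical helper: builds one log line from a failure and a lookup table.
function describeError(
  err: StartupError,
  knownCodes: Record<string, string>
): string {
  // Normalize to a string so numeric and string codes use the same lookup.
  const key = String(err.code);
  // Check own properties only, so inherited names never match a code.
  const meaning = Object.prototype.hasOwnProperty.call(knownCodes, key)
    ? knownCodes[key]
    : "unmapped code, check the official API docs";
  return `[${err.step}] ${key}: ${meaning} (message: ${err.message})`;
}

// Placeholder entry: replace with real codes from the Error Codes Reference.
const knownCodes: Record<string, string> = {
  EXAMPLE_CODE: "placeholder meaning",
};

console.log(
  describeError(
    { step: "init", code: "EXAMPLE_CODE", message: "startup failed" },
    knownCodes
  )
);
// prints "[init] EXAMPLE_CODE: placeholder meaning (message: startup failed)"
```

Keeping the raw code and message in the output means an unmapped code can still be searched for in the reference docs.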

See:
- [Error Codes Reference](../references/error-codes.md)
- [API (official)](../references/api-official.md)
