# Contact Center 5-Minute Preflight Runbook

Run through this checklist before deep debugging. It quickly catches the most common Zoom Contact Center integration failures.

## Skill Doc Standard Note

- The skill entrypoint is `SKILL.md`, which by convention also provides navigation for larger skill docs.
- This runbook is a recommended operational convention, not a required skill file.

## 1) Confirm Integration Path

- Contact Center app inside the Zoom client: use the Zoom Apps SDK APIs and events (`getEngagementContext`, `onEngagementStatusChange`, etc.).
- Website embed: use the Contact Center web SDK or campaign script.
- Native mobile app: use the Android/iOS Contact Center SDK binaries and follow their service lifecycle.

Choosing the wrong integration path is the most common source of confusion.
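
The host-to-SDK mapping can be turned into a preflight check. This is a minimal sketch; the host and SDK labels and the `checkIntegrationPath` helper are hypothetical, not Zoom identifiers.

```javascript
// Assumption: host and SDK labels are hypothetical names chosen for this check.
const EXPECTED_SDK = new Map([
  ["zoom-client-app", "zoom-apps-sdk"],
  ["website", "contact-center-web-sdk"],
  ["android", "contact-center-android-sdk"],
  ["ios", "contact-center-ios-sdk"],
]);

// Returns null when the SDK matches the host, otherwise a mismatch message.
function checkIntegrationPath(host, sdkInUse) {
  const expected = EXPECTED_SDK.get(host);
  if (expected === undefined) {
    throw new Error(`Unknown host: ${host}`);
  }
  return expected === sdkInUse
    ? null
    : `${host} should use ${expected}, not ${sdkInUse}`;
}
```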

## 2) Confirm Required Credentials

- `entryId` is required for chat, video, and ZVA channels.
- `apiKey` is required for scheduled callback and campaign/web-tag scenarios.
- For a Contact Center app inside the Zoom client, validate the app credentials and OAuth setup in Marketplace.
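
The `entryId`/`apiKey` rules can be checked before any SDK call. This is a minimal sketch that only tests for presence, not validity; the channel labels, the config object shape, and `missingCredential` are hypothetical.

```javascript
// Assumption: channel labels are hypothetical; map them to your own config.
const REQUIRED_CREDENTIAL = new Map([
  ["chat", "entryId"],
  ["video", "entryId"],
  ["zva", "entryId"],
  ["scheduledCallback", "apiKey"],
  ["campaign", "apiKey"],
]);

// Returns the name of the missing credential, or null when it is present.
function missingCredential(channel, config) {
  const key = REQUIRED_CREDENTIAL.get(channel);
  if (key === undefined) {
    throw new Error(`Unknown channel: ${channel}`);
  }
  const value = config[key];
  // Treat non-string, empty, and whitespace-only values as missing.
  return typeof value === "string" && value.trim() !== "" ? null : key;
}
```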

## 3) Confirm Lifecycle Order

Common native/mobile order:
1. Initialize the SDK context early in app startup.
2. Get the service instance for the channel.
3. Initialize the service with a `ZoomCCItem`.
4. Register the listener/delegate.
5. Call `login()` where required (typically chat/ZVA).
6. Call `fetchUI()` to present the channel view.
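
One way to verify this order is to log a label at each step in the native app and check the trace afterward. This is a minimal sketch; the step labels and `firstLifecycleProblem` are hypothetical and do not call the native SDK.

```javascript
// Assumption: the app logs these hypothetical labels as it performs each step.
const NATIVE_ORDER = [
  "initContext",
  "getService",
  "initService",
  "registerListener",
  "login",
  "fetchUI",
];

// Returns a description of the first missing or out-of-order step, or null.
function firstLifecycleProblem(trace, loginRequired) {
  const expected = NATIVE_ORDER.filter((step) => loginRequired || step !== "login");
  let previousStep = null;
  let previousIndex = -1;
  for (const step of expected) {
    const index = trace.indexOf(step); // position of the first occurrence
    if (index === -1) return `missing step: ${step}`;
    if (index < previousIndex) return `${step} ran before ${previousStep}`;
    previousStep = step;
    previousIndex = index;
  }
  return null;
}
```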

Web app order (Zoom Apps SDK):
1. Call `zoomSdk.config(...)`.
2. Call `getEngagementContext()` and `getEngagementStatus()` to read the initial state.
3. Subscribe to `onEngagementContextChange` and `onEngagementStatusChange`.
4. Persist state keyed by `engagementId`.
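
The four web steps can be sketched as one bootstrap function. `bootstrapEngagementApp` is a hypothetical name.

```javascript
// Hypothetical helper; the SDK object is passed in so it can be mocked.
async function bootstrapEngagementApp(zoomSdk) {
  // In-memory state keyed by engagementId.
  const stateById = new Map();
  const upsert = (id, patch) =>
    stateById.set(id, { ...stateById.get(id), ...patch });

  // 1. Configure, listing the APIs and events used in `capabilities`.
  await zoomSdk.config({
    version: "0.16.0",
    capabilities: [
      "getEngagementContext",
      "getEngagementStatus",
      "onEngagementContextChange",
      "onEngagementStatusChange",
    ],
  });

  // 2. Read the initial state.
  const [{ engagementContext }, { engagementStatus }] = await Promise.all([
    zoomSdk.callZoomApi("getEngagementContext"),
    zoomSdk.callZoomApi("getEngagementStatus"),
  ]);
  let currentEngagementId = engagementContext.engagementId;
  upsert(currentEngagementId, { context: engagementContext });
  upsert(currentEngagementId, { status: engagementStatus });

  // 3 and 4. Subscribe, filing each update under the current engagementId.
  zoomSdk.addEventListener("onEngagementContextChange", (event) => {
    currentEngagementId = event.engagementContext.engagementId;
    upsert(currentEngagementId, { context: event.engagementContext });
  });
  zoomSdk.addEventListener("onEngagementStatusChange", (event) =>
    upsert(currentEngagementId, { status: event.engagementStatus })
  );

  return stateById;
}
```

The `Map` only lasts for the current page load, so swap in durable storage if state must survive a reload.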

## 4) Confirm Context Switching Behavior

- A single app instance can receive multiple engagement contexts as the agent switches engagements.
- Persist draft and workflow state keyed by `engagementId`.
- Do not assume there is only one active engagement in chat/SMS/email workflows.
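
Keying drafts by `engagementId` keeps one engagement from overwriting another on a switch. This is a minimal sketch, assuming a Web Storage-style backend such as `sessionStorage`; `createDraftStore` and the `zcc-draft:` key prefix are hypothetical.

```javascript
// Hypothetical helper. Assumption: `storage` follows the Web Storage interface
// (getItem returns null for unknown keys).
function createDraftStore(storage) {
  const keyFor = (engagementId) => `zcc-draft:${engagementId}`; // hypothetical prefix
  return {
    save(engagementId, draft) {
      storage.setItem(keyFor(engagementId), JSON.stringify(draft));
    },
    // Returns the saved draft, or null if this engagement has none.
    load(engagementId) {
      const raw = storage.getItem(keyFor(engagementId));
      return raw === null ? null : JSON.parse(raw);
    },
    clear(engagementId) {
      storage.removeItem(keyFor(engagementId));
    },
  };
}
```

A typical use is to call `save` on each edit, `load` when the context changes, and `clear` once an engagement has ended.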

## 5) Confirm Cleanup Semantics

- An end action (`endChat`, `endVideo`, `endScheduledCallback`) ends the session but does not release the service.
- Run the platform-specific cleanup separately (`logout`/`logoff`, release/uninitialize APIs).
- On iOS, forward app lifecycle callbacks (`appDidBecomeActive`, `appWillTerminate`, etc.) to `ZoomCCInterface`.
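
The difference between ending and releasing can be sketched as a teardown sequence. It assumes a hypothetical adapter around the native service whose methods resolve when the step completes; `signOut` stands in for `logout`/`logoff`, `release` for the release/uninitialize API, and the end, sign-out, release order is also an assumption.

```javascript
// Channel labels are hypothetical; the end action names come from the list above.
const END_ACTIONS = new Map([
  ["chat", "endChat"],
  ["video", "endVideo"],
  ["scheduledCallback", "endScheduledCallback"],
]);

// Runs every cleanup step even if an earlier one fails; returns the failures.
async function teardown(channel, adapter) {
  const endAction = END_ACTIONS.get(channel);
  if (endAction === undefined) {
    throw new Error(`Unknown channel: ${channel}`);
  }
  const failures = [];
  // Assumption: `signOut` and `release` are hypothetical adapter methods.
  for (const step of [endAction, "signOut", "release"]) {
    try {
      await adapter[step]();
    } catch (error) {
      failures.push({ step, error });
    }
  }
  return failures;
}
```

Collecting failures instead of stopping at the first one means a failed end action does not skip the release step.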

## 6) Version + Drift Checks

- Zoom enforces minimum SDK versions quarterly (on the first weekend of February, May, August, and November).
- Re-check the docs and changelog before each release; names and signatures can drift between versions.
- Watch for deprecations:
  - iOS `onService:error:detail:` is deprecated in favor of `onService:error:detail:description:`.
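
The quarterly schedule can drive a release reminder. This is a minimal sketch that uses the first Saturday of each enforcement month as the reminder date; confirm exact dates against Zoom's published policy. Both function names are hypothetical.

```javascript
// Zero-based months: February, May, August, November.
const ENFORCEMENT_MONTHS = [1, 4, 7, 10];
const WEEKEND_MS = 2 * 24 * 60 * 60 * 1000;

// Returns the first Saturday of the month as a UTC date.
function firstSaturday(year, month) {
  const weekday = new Date(Date.UTC(year, month, 1)).getUTCDay(); // 0 = Sunday, 6 = Saturday
  return new Date(Date.UTC(year, month, 1 + (6 - weekday)));
}

// Returns the reminder Saturday whose weekend is in progress or coming up next.
function nextEnforcementWeekend(now) {
  const year = now.getUTCFullYear();
  return [year, year + 1]
    .flatMap((y) => ENFORCEMENT_MONTHS.map((m) => firstSaturday(y, m)))
    .find((saturday) => saturday.getTime() + WEEKEND_MS > now.getTime());
}
```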

## 7) Quick Probes

- The app context and status APIs return valid values.
- Engagement events fire when the agent switches engagements.
- Chat, video, and scheduled callback can each be started and ended once without leaving stale state.
- Web integrations are not blocked by CSP or domain allow-list rules.
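
For the CSP probe, browsers dispatch a standard `securitypolicyviolation` event when a policy is violated. This is a minimal sketch that records those events; `recordCspViolations` is a hypothetical helper, and it does not detect domain allow-list blocks enforced outside CSP.

```javascript
// Hypothetical helper. Pass `document` in the browser, before the SDK script loads.
function recordCspViolations(target) {
  const violations = [];
  target.addEventListener("securitypolicyviolation", (event) => {
    // blockedURI and effectiveDirective are standard fields on this event.
    violations.push({
      blockedURI: event.blockedURI,
      directive: event.effectiveDirective,
    });
  });
  // The returned array fills in as violations occur.
  return violations;
}
```

After starting a channel, inspect the array: any entry pointing at a Zoom host names the directive that needs updating.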

## 8) Fast Decision Tree

- No engagement data in the Contact Center app -> capabilities missing from the SDK `config` call, or wrong runtime context.
- Channel UI does not open -> invalid `entryId`/`apiKey`, missing initialization, or wrong service/channel mapping.
- Events do not fire on switch/end -> listeners attached too late or removed incorrectly.
- Rejoin fails on mobile -> deep-link/URL scheme configuration mismatch.
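
Two of these branches can be checked mechanically: missing `config` capabilities and a deep-link scheme mismatch. This is a minimal sketch; both helpers and their inputs are hypothetical, and it assumes capability names match the API and event names your app uses.

```javascript
// Hypothetical helper: APIs/events the app uses but did not declare in config.
// Assumption: capability names match the API and event names.
function missingCapabilities(used, declared) {
  const declaredSet = new Set(declared);
  return used.filter((name) => !declaredSet.has(name));
}

// Hypothetical helper: does the rejoin link use the scheme the app registered?
function schemeMatches(rejoinLink, registeredScheme) {
  // URL lowercases the scheme and keeps the trailing colon in `protocol`.
  const { protocol } = new URL(rejoinLink);
  return protocol === `${registeredScheme.toLowerCase()}:`;
}
```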

