---
name: build-zoom-contact-center-app
description: "Reference skill for Zoom Contact Center. Use after routing to a contact-center workflow when implementing app, web, or native integrations; engagement context and state handling; campaigns; callbacks; or version-drift troubleshooting."
triggers:
  - "contact center sdk"
  - "zoom contact center"
  - "zcc"
  - "engagement context"
  - "engagement status"
  - "campaign sdk"
  - "scheduled callback"
  - "getengagementcontext"
  - "onengagementstatuschange"
  - "zoom contact center app"
---

# /build-zoom-contact-center-app

Background reference and implementation guidance for Zoom Contact Center integrations across three surfaces:
- Contact Center apps in the Zoom client (Zoom Apps SDK path)
- Web channel embeds (chat/video/campaign)
- Native mobile SDKs (Android/iOS)

Official docs:
- https://developers.zoom.us/docs/contact-center/
- https://developers.zoom.us/docs/contact-center/web/sdk-reference/
- https://marketplacefront.zoom.us/sdk/contact/android/index.html
- https://marketplacefront.zoom.us/sdk/contact/ios/index.html

## Routing Guardrail

- If the user is building an app inside the Zoom Contact Center desktop client, stay on the Zoom Apps SDK path and use this skill plus [../zoom-apps-sdk/SKILL.md](../zoom-apps-sdk/SKILL.md).
- If the user is embedding chat/video widgets on a website, route to [web/SKILL.md](web/SKILL.md).
- If the user is integrating native Android or iOS SDK binaries, route to [android/SKILL.md](android/SKILL.md) or [ios/SKILL.md](ios/SKILL.md).
- If the user needs Contact Center call-control or queue APIs, chain with [../rest-api/SKILL.md](../rest-api/SKILL.md).

## Quick Links

Start here:
1. [concepts/architecture-and-lifecycle.md](concepts/architecture-and-lifecycle.md)
2. [scenarios/high-level-scenarios.md](scenarios/high-level-scenarios.md)
3. [references/forum-top-questions.md](references/forum-top-questions.md)
4. [references/versioning-and-compatibility.md](references/versioning-and-compatibility.md)
5. [references/samples-validation.md](references/samples-validation.md)
6. [references/environment-variables.md](references/environment-variables.md)
7. [troubleshooting/common-drift-and-breaks.md](troubleshooting/common-drift-and-breaks.md)
8. [RUNBOOK.md](RUNBOOK.md)

Platform skills:
- [android/SKILL.md](android/SKILL.md)
- [ios/SKILL.md](ios/SKILL.md)
- [web/SKILL.md](web/SKILL.md)

## Documentation Structure

```
contact-center/
├── SKILL.md
├── RUNBOOK.md
├── concepts/
│   └── architecture-and-lifecycle.md
├── scenarios/
│   └── high-level-scenarios.md
├── references/
│   ├── forum-top-questions.md
│   ├── versioning-and-compatibility.md
│   ├── samples-validation.md
│   └── environment-variables.md
├── troubleshooting/
│   └── common-drift-and-breaks.md
├── android/
│   ├── SKILL.md
│   ├── concepts/sdk-lifecycle.md
│   ├── examples/service-patterns.md
│   ├── references/android-reference-map.md
│   └── troubleshooting/common-issues.md
├── ios/
│   ├── SKILL.md
│   ├── concepts/sdk-lifecycle.md
│   ├── examples/service-patterns.md
│   ├── references/ios-reference-map.md
│   └── troubleshooting/common-issues.md
└── web/
    ├── SKILL.md
    ├── concepts/lifecycle-and-events.md
    ├── examples/app-context-and-state.md
    ├── references/web-reference-map.md
    └── troubleshooting/common-issues.md
```

## Common Lifecycle Pattern

1. Initialize the platform context early.
2. Build a channel item: `entryId` for chat, video, and Zoom Virtual Agent (ZVA); `apiKey` for scheduled callback and campaign flows.
3. Get the service/client instance for that channel.
4. Register listeners/delegates before any user interaction, so early state events are not missed.
5. Start the flow (`fetchUI`, `startVideo`, or the web SDK open/show path).
6. Handle engagement state changes (`start`, `hold`, `resume`, `end`) and context switching.
7. End the flow and release resources (`endChat`/`endVideo`, `logout`/`logoff`, uninitialize/release).
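
The steps above can be sketched as a platform-neutral wrapper that makes the ordering explicit. This is a minimal sketch: only `entryId`, `apiKey`, and the four state names come from the list, while `PlatformAdapter`, `ChannelService`, their methods, and the channel kind strings are hypothetical stand-ins for whatever the Android, iOS, or web SDK actually exposes.

```typescript
// Assumption: all type and method names here are hypothetical, not Zoom SDK APIs.
type EntryKind = "chat" | "video" | "zva";
type ApiKeyKind = "scheduledCallback" | "campaign";
type ChannelItem =
  | { kind: EntryKind; entryId: string }
  | { kind: ApiKeyKind; apiKey: string };
type EngagementState = "start" | "hold" | "resume" | "end";
type ChannelIds = { entryId?: string; apiKey?: string };

interface ChannelService {
  addListener(listener: (state: EngagementState) => void): void;
  start(): void; // stands in for fetchUI / startVideo / web open-show
  release(): void; // stands in for end, logout/logoff, and uninitialize
}

interface PlatformAdapter {
  initialize(): void;
  getService(item: ChannelItem): ChannelService;
}

// Step 2: pick the identifier the channel needs and fail fast if it is missing.
function buildChannelItem(
  kind: EntryKind | ApiKeyKind,
  ids: ChannelIds,
): ChannelItem {
  if (kind === "scheduledCallback" || kind === "campaign") {
    if (!ids.apiKey) throw new Error(`${kind} requires apiKey`);
    return { kind, apiKey: ids.apiKey };
  }
  if (!ids.entryId) throw new Error(`${kind} requires entryId`);
  return { kind, entryId: ids.entryId };
}

function runEngagement(
  platform: PlatformAdapter,
  kind: EntryKind | ApiKeyKind,
  ids: ChannelIds,
  onState: (state: EngagementState) => void,
): void {
  platform.initialize(); // step 1
  const service = platform.getService(buildChannelItem(kind, ids)); // steps 2-3

  let released = false;
  // Step 4: the listener is attached before start() is called.
  service.addListener((state) => {
    if (released) return; // ignore events that arrive after cleanup
    try {
      onState(state); // step 6
    } finally {
      if (state === "end") {
        released = true;
        service.release(); // step 7: runs once, even if onState throws
      }
    }
  });

  service.start(); // step 5
}
```

The `released` flag keeps cleanup idempotent in case a platform delivers `end` more than once.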

## High-Level Scenarios

- Agent side-panel app that stores notes per `engagementId` so they survive context switching.
- Browser chat/video campaigns launched from web tags.
- Native mobile customer app for chat/video/scheduled callback.
- Campaign-driven channel selection (chat, ZVA, video, scheduled callback).
- Rejoin flow for dropped video engagements on mobile.
- Smart Embed CRM softphone with `postMessage` event contracts.
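
For the agent side-panel scenario, the core idea is to key state by `engagementId` rather than holding one global draft. A minimal in-memory sketch, assuming a hypothetical `EngagementNotes` class whose methods you would call from your own engagement context and status handlers (confirm the actual event payload fields against the SDK version in use):

```typescript
// Assumption: EngagementNotes and its methods are hypothetical, not Zoom SDK APIs.
type EngagementStatus = "start" | "hold" | "resume" | "end";

class EngagementNotes {
  private notes = new Map<string, string>();
  private activeId: string | null = null;

  // Call on a context switch; returns the saved note to render ("" if none).
  switchTo(engagementId: string): string {
    this.activeId = engagementId;
    return this.notes.get(engagementId) ?? "";
  }

  // Store the draft under the engagement that is currently active.
  save(text: string): void {
    if (this.activeId === null) throw new Error("no active engagement");
    this.notes.set(this.activeId, text);
  }

  // On "end", drop that engagement's entry and return its final note.
  // Other statuses leave the stored notes untouched.
  handleStatus(
    engagementId: string,
    engagementStatus: EngagementStatus,
  ): string | undefined {
    if (engagementStatus !== "end") return undefined;
    const finalNote = this.notes.get(engagementId);
    this.notes.delete(engagementId);
    if (this.activeId === engagementId) this.activeId = null;
    return finalNote;
  }
}
```

`handleStatus` takes the `engagementId` explicitly because the engagement that ends may not be the one on screen. An in-memory `Map` is lost on reload, so notes that must outlive the page need persistent storage.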

See [scenarios/high-level-scenarios.md](scenarios/high-level-scenarios.md) for details on each scenario.
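
For the Smart Embed scenario, the CRM page receives `postMessage` events from an embedded frame, so it should check the sender's origin and the message shape before acting. A minimal sketch, assuming a hypothetical `{ type, data }` envelope; the real origin, event names, and payload fields must come from the Smart Embed contract.

```typescript
// Assumption: the { type, data } envelope and these names are hypothetical.
interface FrameMessage {
  origin: string;
  data: unknown;
}
type PayloadHandler = (payload: unknown) => void;

// Returns a listener that reports whether the message was dispatched.
function createMessageRouter(
  trustedOrigin: string,
  handlers: Map<string, PayloadHandler>,
): (event: FrameMessage) => boolean {
  return (event) => {
    // Exact match only: a prefix or substring check accepts look-alike hosts.
    if (event.origin !== trustedOrigin) return false;

    const message = event.data;
    if (typeof message !== "object" || message === null) return false;

    const { type, data } = message as { type?: unknown; data?: unknown };
    if (typeof type !== "string") return false;

    // Unknown event types are skipped rather than treated as errors.
    const handler = handlers.get(type);
    if (handler === undefined) return false;

    handler(data);
    return true;
  };
}
```

In a browser, the returned function can be passed to `window.addEventListener("message", ...)`, since a `MessageEvent` carries both `origin` and `data`. Skipping unknown types keeps the page working if a newer embed version adds events.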

## Chaining

- Auth and in-client app identity: [../zoom-apps-sdk/SKILL.md](../zoom-apps-sdk/SKILL.md) and [../oauth/SKILL.md](../oauth/SKILL.md)
- Contact Center REST workflows: [../rest-api/SKILL.md](../rest-api/SKILL.md)
- Cobrowse on web voice/chat channels: [../cobrowse-sdk/SKILL.md](../cobrowse-sdk/SKILL.md)

## Environment Variables

- See [references/environment-variables.md](references/environment-variables.md) for standardized `.env` keys and where to find each value.
