# Contact Center Android 5-Minute Preflight Runbook

Use this before deep debugging.

## Skill Doc Standard Note

- Skill entrypoint is `SKILL.md`.
- This runbook is an operational convention (recommended), not a required skill file.
- SDK/API names can change between versions; validate current names against the official docs and `raw-docs/` before release.

## 1) Confirm Integration Surface

- Confirm which channel the Android app targets and which integration mode it uses.
- The Contact Center app path and the web embed path follow different lifecycle rules; do not reuse one path's sequence for the other.
- For the mobile SDK, verify the native service lifecycle and the listener registration order.

## 2) Confirm Required Credentials

- `entryId` is required for chat, video, and ZVA (Zoom Virtual Agent) entry points.
- `apiKey` is required for scheduled callback and campaign/tag use cases.
- If the integration needs in-client app behavior, verify the Zoom App credentials and required scopes.
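
The `entryId`/`apiKey` split can be checked before any SDK call, so a missing value fails early with a clear name. This is a minimal sketch; `UseCase` and `CredentialPreflight` are hypothetical app-side helpers, not SDK types, and the check only tests presence, not validity.

```java
import java.util.EnumSet;
import java.util.Optional;
import java.util.Set;

// Hypothetical enum mirroring the checklist; these are not SDK constants.
enum UseCase { CHAT, VIDEO, ZVA, SCHEDULED_CALLBACK, CAMPAIGN_OR_TAG }

// Hypothetical helper: reports which required credential is absent.
final class CredentialPreflight {
    private static final Set<UseCase> NEEDS_ENTRY_ID =
            EnumSet.of(UseCase.CHAT, UseCase.VIDEO, UseCase.ZVA);

    private CredentialPreflight() {}

    /** Returns the name of the missing credential, or empty if it is present. */
    static Optional<String> missing(UseCase useCase, String entryId, String apiKey) {
        if (NEEDS_ENTRY_ID.contains(useCase)) {
            return isBlank(entryId) ? Optional.of("entryId") : Optional.empty();
        }
        // The remaining use cases (scheduled callback, campaign/tag) need apiKey.
        return isBlank(apiKey) ? Optional.of("apiKey") : Optional.empty();
    }

    private static boolean isBlank(String value) {
        return value == null || value.trim().isEmpty();
    }
}
```

For example, `CredentialPreflight.missing(UseCase.CHAT, null, "key")` reports `entryId` even though an `apiKey` was supplied.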

## 3) Confirm Lifecycle Order

1. Initialize the SDK context early, before requesting any channel service.
2. Get the channel service and register listeners before triggering any action.
3. Authenticate (log in) where the channel requires it.
4. Start or fetch the channel UI and handle engagement status transitions.
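
These four steps can be enforced with a small guard that rejects out-of-order calls during debugging. This is a sketch under the assumption that each step is wrapped in a `Runnable` holding the real SDK call; `StartupOrder` and its `Step` names are hypothetical.

```java
import java.util.EnumSet;
import java.util.Set;

// Hypothetical debug guard; not part of the Contact Center SDK.
final class StartupOrder {
    // Declaration order is the required execution order.
    enum Step { INIT_CONTEXT, REGISTER_LISTENERS, LOGIN, START_UI }

    private final boolean loginRequired;
    private final Set<Step> done = EnumSet.noneOf(Step.class);

    StartupOrder(boolean loginRequired) {
        this.loginRequired = loginRequired;
    }

    /** Runs the action only if every earlier required step has completed. */
    void run(Step step, Runnable action) {
        for (Step earlier : Step.values()) {
            if (earlier == step) {
                break;
            }
            if (earlier == Step.LOGIN && !loginRequired) {
                continue; // Login is optional for this channel.
            }
            if (!done.contains(earlier)) {
                throw new IllegalStateException(step + " attempted before " + earlier);
            }
        }
        action.run();
        done.add(step); // Marked only if the action returned without throwing.
    }
}
```

The guard treats a step as complete when its action returns. If login completes asynchronously, record that step from the success callback instead.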

## 4) Confirm Event/State Handling

- Track state by `engagementId`; do not assume the app only ever has one engagement.
- Handle context-switch events without losing drafts or chat workflow state.
- Keep service/channel state isolated per active engagement.
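
One way to satisfy these rules is to key all state by `engagementId` and treat a context switch as a pointer change rather than a reset. This is a minimal sketch that stores only a draft string; `EngagementStore`, `onContextSwitch`, and `onEnded` are hypothetical names to be called from the real SDK listeners.

```java
import java.util.HashMap;
import java.util.Map;

// Hypothetical app-side store; not an SDK class.
final class EngagementStore {
    private final Map<String, String> draftsById = new HashMap<>();
    private String activeId;

    /** Changes the active engagement without touching any stored draft. */
    synchronized void onContextSwitch(String engagementId) {
        activeId = engagementId;
        draftsById.putIfAbsent(engagementId, "");
    }

    /** Saves the draft for the active engagement only. */
    synchronized void saveDraft(String text) {
        if (activeId == null) {
            throw new IllegalStateException("no active engagement");
        }
        draftsById.put(activeId, text);
    }

    /** Returns the active draft, or an empty string if nothing is active. */
    synchronized String activeDraft() {
        return activeId == null ? "" : draftsById.get(activeId);
    }

    /** Drops state for the ended engagement and leaves the others intact. */
    synchronized void onEnded(String engagementId) {
        draftsById.remove(engagementId);
        if (engagementId.equals(activeId)) {
            activeId = null;
        }
    }
}
```

The methods are `synchronized` so the store can be called from more than one thread.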

## 5) Confirm Cleanup + Upgrade Posture

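- End the channel session and release service resources cleanly.
- Forwarding app lifecycle callbacks is an iOS integration step; on Android, confirm cleanup runs when the component that owns the session is torn down.
- Re-check release notes for renamed or deprecated methods before upgrading.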
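
Cleanup is easier to get right when teardown steps are registered as resources are acquired and then run in reverse order. This is a sketch, assuming each step wraps the real SDK call (end session, remove listener, release service); `SessionCleanup` is a hypothetical helper, and the reverse order is an assumption to verify against the SDK docs.

```java
import java.util.ArrayDeque;
import java.util.Deque;

// Hypothetical helper; assumes teardown should mirror setup in reverse order.
final class SessionCleanup implements AutoCloseable {
    private final Deque<Runnable> steps = new ArrayDeque<>();

    /** Registers a teardown step right after its resource is acquired. */
    void register(Runnable step) {
        steps.push(step);
    }

    /** Runs every step once, newest first, even if one of them throws. */
    @Override
    public void close() {
        RuntimeException first = null;
        while (!steps.isEmpty()) {
            try {
                steps.pop().run();
            } catch (RuntimeException e) {
                if (first == null) {
                    first = e;
                } else if (e != first) {
                    first.addSuppressed(e); // Keep later failures visible.
                }
            }
        }
        if (first != null) {
            throw first;
        }
    }
}
```

Because each step is popped before it runs, a second `close()` call is a no-op, so it is safe to invoke from both an end-of-engagement callback and `onDestroy()` on the same thread.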

## 6) Quick Probes

- Engagement context/status APIs return valid values.
- The start/end flow completes end-to-end at least once for the target channel.
- Listener callbacks fire on switch and end events and carry no stale state.
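
The callback probe can be made repeatable by listing the expected event and `engagementId` pairs up front and recording what arrives. This is a minimal sketch; `CallbackProbe` and the event labels are hypothetical, and `record` is assumed to be called from the real SDK listeners.

```java
import java.util.ArrayList;
import java.util.Arrays;
import java.util.List;
import java.util.Set;
import java.util.TreeSet;
import java.util.concurrent.ConcurrentHashMap;
import java.util.concurrent.CopyOnWriteArrayList;
import java.util.concurrent.CountDownLatch;
import java.util.concurrent.TimeUnit;

// Hypothetical test probe; keys use the assumed format "event:engagementId".
final class CallbackProbe {
    private final Set<String> pending = ConcurrentHashMap.newKeySet();
    private final List<String> unexpected = new CopyOnWriteArrayList<>();
    private final CountDownLatch latch;

    CallbackProbe(String... expectedKeys) {
        pending.addAll(Arrays.asList(expectedKeys));
        latch = new CountDownLatch(pending.size());
    }

    /** Duplicates and unknown pairs are kept as possible stale state. */
    void record(String event, String engagementId) {
        String key = event + ":" + engagementId;
        if (pending.remove(key)) {
            latch.countDown();
        } else {
            unexpected.add(key);
        }
    }

    /** Waits up to the timeout, then returns the keys that never arrived. */
    Set<String> awaitMissing(long timeout, TimeUnit unit) {
        try {
            latch.await(timeout, unit);
        } catch (InterruptedException e) {
            Thread.currentThread().interrupt(); // Preserve the interrupt flag.
        }
        return new TreeSet<>(pending);
    }

    List<String> unexpected() {
        return new ArrayList<>(unexpected);
    }
}
```

Call `awaitMissing` from a test or background thread; blocking the main thread would also block any callback delivered there.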

## 7) Fast Decision Tree

- UI does not open -> invalid `entryId`/`apiKey`, or a skipped step in the init/listener sequence.
- Events are missing -> listener registered too late or detached unexpectedly.
- Rejoin/resume fails -> lifecycle callbacks mishandled, or deep-link/scheme config mismatch.
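
The missing-events branch can be narrowed down by logging a label at each call site and checking the order afterwards. This is a sketch that assumes one session per trail; `ListenerTriage` is a hypothetical helper, and the labels (`addListener`, `startUi`, `removeListener`, `endSession`) are app-defined log markers.

```java
import java.util.List;

// Hypothetical triage helper; the labels are app-defined log markers.
final class ListenerTriage {
    private ListenerTriage() {}

    /** Inspects the ordered labels of a single session (assumed) for ordering bugs. */
    static String diagnose(List<String> trail) {
        int added = trail.indexOf("addListener");
        int started = trail.indexOf("startUi");
        int removed = trail.indexOf("removeListener");
        int ended = trail.indexOf("endSession");

        if (added < 0) {
            return "listener never registered";
        }
        if (started >= 0 && added > started) {
            return "listener registered too late";
        }
        // Removal counts as early if the session had not ended yet.
        if (removed >= 0 && (ended < 0 || removed < ended)) {
            return "listener detached before session end";
        }
        return "ordering looks correct";
    }
}
```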

## 8) Source Checkpoints

### Official docs

- https://developers.zoom.us/docs/contact-center/android/
- https://marketplacefront.zoom.us/sdk/contact/android/index.html

### Raw docs in repo

- `raw-docs/developers.zoom.us/docs/contact-center/android/`
- `raw-docs/marketplacefront.zoom.us/sdk/contact/android/`
