---
name: contact-center/android
description: "Zoom Contact Center SDK for Android. Use for native Android chat/video/ZVA/scheduled callback integrations, campaign mode, service lifecycle, and rejoin handling."
user-invocable: false
triggers:
  - "contact center android"
  - "zcc android"
  - "zoomccinterface android"
  - "zoomccchatservice"
  - "zoomccvideoservice"
  - "releasezoomccservice"
  - "android rejoin"
---

# Zoom Contact Center SDK - Android

Official docs:
- https://developers.zoom.us/docs/contact-center/android/
- https://marketplacefront.zoom.us/sdk/contact/android/index.html

## Quick Links

1. [concepts/sdk-lifecycle.md](concepts/sdk-lifecycle.md)
2. [examples/service-patterns.md](examples/service-patterns.md)
3. [references/android-reference-map.md](references/android-reference-map.md)
4. [troubleshooting/common-issues.md](troubleshooting/common-issues.md)

## SDK Surface Summary

- SDK manager: `ZoomCCInterface`
- Channel services:
  - `getZoomCCChatService()`
  - `getZoomCCVideoService()`
  - `getZoomCCZVAService()`
  - `getZoomCCScheduledCallbackService()`
- Campaign mode: supported through the web campaign service and campaign metadata.
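
A minimal sketch of routing each channel to its service getter from one place. Only the four getter names come from the list above. `Channel`, `ServiceSource`, `ServiceRouter`, and the shared return type `S` are hypothetical stand-ins, so check the SDK reference for the real signatures and return types.

```java
/** Hypothetical enum (not an SDK type) naming the four channels. */
enum Channel { CHAT, VIDEO, ZVA, SCHEDULED_CALLBACK }

/**
 * Hypothetical stand-in for ZoomCCInterface.
 * Assumption: the app wraps every service in one common type S.
 */
interface ServiceSource<S> {
    S getZoomCCChatService();
    S getZoomCCVideoService();
    S getZoomCCZVAService();
    S getZoomCCScheduledCallbackService();
}

/** Hypothetical helper that keeps the channel-to-getter mapping in one place. */
final class ServiceRouter {
    private ServiceRouter() {}

    /** Calls the getter that matches the requested channel. */
    static <S> S serviceFor(Channel channel, ServiceSource<S> source) {
        switch (channel) {
            case CHAT:
                return source.getZoomCCChatService();
            case VIDEO:
                return source.getZoomCCVideoService();
            case ZVA:
                return source.getZoomCCZVAService();
            case SCHEDULED_CALLBACK:
                return source.getZoomCCScheduledCallbackService();
            default:
                throw new IllegalArgumentException("Unsupported channel: " + channel);
        }
    }
}
```

Putting the getters behind a small interface lets unit tests substitute a fake source without loading the SDK.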

## Hard Guardrails

- Initialize the SDK in `Application.onCreate`.
- Use `ZoomCCItem` to define the channel and its identifiers.
- Use `entryId` for chat, video, and ZVA.
- Use `apiKey` for scheduled callback and campaign mode.
- Release every service you acquired on teardown.
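
The guardrails above can be sketched as an app-side check that enforces initialization order, picks `entryId` or `apiKey`, and tracks releases. It makes no SDK calls. `Channel`, `GuardedSession`, its methods, the `campaignMode` flag, and the `release` callback are all hypothetical, and treating campaign mode as overriding the channel's identifier is an assumption.

```java
import java.util.ArrayDeque;
import java.util.Deque;

/** Hypothetical enum (not an SDK type) naming the four channels. */
enum Channel { CHAT, VIDEO, ZVA, SCHEDULED_CALLBACK }

/** Hypothetical app-side guard; it validates inputs but never calls the SDK. */
final class GuardedSession {
    private final Deque<Runnable> releasers = new ArrayDeque<>();
    private boolean initialized;

    /** Call after the SDK has been initialized in Application.onCreate. */
    void markInitialized() {
        initialized = true;
    }

    /** Assumption: campaign mode needs apiKey whatever the channel is. */
    static boolean usesApiKey(Channel channel, boolean campaignMode) {
        return campaignMode || channel == Channel.SCHEDULED_CALLBACK;
    }

    /**
     * Returns the identifier to place in ZoomCCItem and records how to
     * release the service. The release callback would wrap the SDK's release call.
     */
    String open(Channel channel, boolean campaignMode,
                String entryId, String apiKey, Runnable release) {
        if (!initialized) {
            throw new IllegalStateException("Initialize the SDK first");
        }
        boolean needsKey = usesApiKey(channel, campaignMode);
        String id = needsKey ? apiKey : entryId;
        if (id == null || id.isEmpty()) {
            throw new IllegalArgumentException(
                    "Missing " + (needsKey ? "apiKey" : "entryId") + " for " + channel);
        }
        releasers.push(release);
        return id;
    }

    /** Runs each recorded release once, most recently opened first. */
    void teardown() {
        while (!releasers.isEmpty()) {
            releasers.pop().run();
        }
    }
}
```

Because `teardown()` removes each callback before running it, calling it a second time releases nothing twice.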

## Common Chains

- Contact Center app and engagement context: [../../zoom-apps-sdk/SKILL.md](../../zoom-apps-sdk/SKILL.md)
- Contact Center API automation: [../../rest-api/SKILL.md](../../rest-api/SKILL.md)

## Operations

- [RUNBOOK.md](RUNBOOK.md) - 5-minute preflight and debugging checklist.
