# Android SDK Lifecycle

## Startup

1. Initialize the SDK once, in `Application.onCreate`.
2. Optionally set or update the user name in the SDK context before launching a channel.
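
The startup steps can be sketched as a small guard around the SDK. This is a minimal sketch, not the SDK's API: `SdkStartup`, `Sdk`, `initialize`, and `setUserName` are the app's own helper names, wrapping `ZoomCCInterface.init(...)` and `ZoomCCInterface.setContext(...)`. The guard keeps the order above by rejecting a name update before initialization.

```java
import java.util.concurrent.atomic.AtomicBoolean;

final class SdkStartup {
    /** App-side wrapper around ZoomCCInterface. */
    interface Sdk {
        void initialize();              // wraps ZoomCCInterface.init(...)
        void setUserName(String name);  // wraps ZoomCCInterface.setContext(...)
    }

    private final Sdk sdk;
    private final AtomicBoolean initialized = new AtomicBoolean(false);

    SdkStartup(Sdk sdk) {
        this.sdk = sdk;
    }

    /** Intended for Application.onCreate; calls after the first are ignored. */
    void initializeOnce() {
        if (initialized.compareAndSet(false, true)) {
            sdk.initialize();
        }
    }

    /** Optional step before channel launch; null or empty names are skipped. */
    void updateUserName(String name) {
        // Keep the order above: initialize first, then set the user name.
        if (!initialized.get()) {
            throw new IllegalStateException("SDK not initialized");
        }
        if (name != null && !name.isEmpty()) {
            sdk.setUserName(name);
        }
    }
}
```

Holding one `SdkStartup` instance on the `Application` keeps a later Activity from triggering a second initialization.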

## Channel Initialization

1. Get the channel service from `ZoomCCInterface`.
2. Build a `ZoomCCItem` with:
   - `sdkType`
   - `entryId` or `apiKey`
   - `serverType`
   - campaign fields, when needed
3. Call `service.init(item)`.
4. Add one or more listeners.
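
The sequence above can be sketched with stand-in types. `Item`, `Service`, `ServiceProvider`, and `Listener` are the sketch's own substitutes for `ZoomCCItem`, the channel service, `ZoomCCInterface`, and the SDK listeners. `getService` is the app's own helper around the per-channel factories such as `getZoomCCChatService()`; campaign fields are omitted.

```java
import java.util.List;

final class ChannelInit {
    /** Stand-in for ZoomCCItem. */
    static final class Item {
        final ZoomCCIInterfaceType sdkType;
        final String entryId;
        final String apiKey;
        final CCServerType serverType;

        private Item(ZoomCCIInterfaceType sdkType, String entryId, String apiKey, CCServerType serverType) {
            this.sdkType = sdkType;
            this.entryId = entryId;
            this.apiKey = apiKey;
            this.serverType = serverType;
        }

        // entryId for chat/video/ZVA; apiKey for scheduled callback and campaign mode.
        static Item withEntryId(ZoomCCIInterfaceType sdkType, String entryId, CCServerType serverType) {
            return new Item(sdkType, entryId, null, serverType);
        }

        static Item withApiKey(ZoomCCIInterfaceType sdkType, String apiKey, CCServerType serverType) {
            return new Item(sdkType, null, apiKey, serverType);
        }
    }

    /** Stand-in for an SDK listener such as ZoomCCChatListener. */
    interface Listener {
        void onClientEvent(ClientEvent event);
    }

    /** Stand-in for the channel service. */
    interface Service {
        void init(Item item);
        void addListener(Listener listener);
    }

    /** App-side helper that calls the matching ZoomCCInterface factory, such as getZoomCCChatService(). */
    interface ServiceProvider {
        Service getService(ZoomCCIInterfaceType sdkType);
    }

    /** Gets the service, initializes it with the item, then attaches listeners. */
    static Service initChannel(ServiceProvider provider, Item item, List<Listener> listeners) {
        Service service = provider.getService(item.sdkType);
        service.init(item);
        for (Listener listener : listeners) {
            service.addListener(listener);
        }
        return service;
    }
}
```

The two factory methods make the choice between `entryId` and `apiKey` explicit at the call site.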

## Launch

1. Chat/ZVA:
   - Call `login()`, then `fetchUI()`.
2. Video:
   - Configure preview and auto-join options as needed.
   - Call `fetchUI()`; the video flow typically handles login internally.
3. Scheduled callback:
   - Initialize the service with `apiKey`.
   - Call `fetchUI()`.
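
The per-channel launch order can be sketched as a single dispatch. `Channel` and `Service` are the sketch's own stand-in types; the method names are the SDK's.

```java
final class ChannelLauncher {
    /** The sketch's own channel enum. */
    enum Channel { CHAT, ZVA, VIDEO, SCHEDULED_CALLBACK }

    /** Stand-in for the channel services. */
    interface Service {
        void login();
        void fetchUI();
        void setVideoPreviewOption(VideoPreviewOption option);
        void setAutoJoinWhenVideoCreated(boolean autoJoin);
        void init(ZoomCCItem item);
    }

    /** Runs the channel-specific preparation, then opens the UI. */
    static void launch(Channel channel, Service service, ZoomCCItem callbackItem) {
        switch (channel) {
            case CHAT:
            case ZVA:
                service.login();
                break;
            case VIDEO:
                // Example option values; no explicit login() for video.
                service.setVideoPreviewOption(VideoPreviewOption.ZmCCVideoPreviewOptionDefault);
                service.setAutoJoinWhenVideoCreated(false);
                break;
            case SCHEDULED_CALLBACK:
                // callbackItem is a ZoomCCItem built with apiKey.
                service.init(callbackItem);
                break;
        }
        // Every channel ends with fetchUI().
        service.fetchUI();
    }
}
```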

## End and Cleanup

1. End the engagement (`endChat` / `endVideo`) when needed.
2. Call `logoff()` when you need to stop callbacks.
3. Call `releaseZoomCCService(key)` in teardown paths such as `onDestroy`.
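
A minimal teardown sketch that follows this order. The method names `endChat`, `endVideo`, `logoff`, and `releaseZoomCCService` come from the steps above; the key is the channel's `entryId` or `apiKey`, and the `Session`, `Registry`, and `Engagement` types are the sketch's own.

```java
final class ChannelTeardown {
    /** Marker for which engagement, if any, should be ended. */
    enum Engagement { NONE, CHAT, VIDEO }

    /** Stand-in for the channel service. */
    interface Session {
        void endChat();
        void endVideo();
        void logoff();
    }

    /** Stand-in for ZoomCCInterface; the key is the channel's entryId or apiKey. */
    interface Registry {
        void releaseZoomCCService(String key);
    }

    /** Ends the engagement, optionally logs off, and always releases the service. */
    static void teardown(Session session, Registry registry, String key,
                         Engagement active, boolean stopCallbacks) {
        try {
            if (active == Engagement.CHAT) {
                session.endChat();
            } else if (active == Engagement.VIDEO) {
                session.endVideo();
            }
            if (stopCallbacks) {
                session.logoff();
            }
        } finally {
            // Runs even if ending the engagement or logging off throws.
            registry.releaseZoomCCService(key);
        }
    }
}
```

Placing the release in `finally` means a failure in an earlier step does not skip it when this runs from `onDestroy`.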

## Campaign Mode

1. Request campaigns with the campaign API key.
2. Select a channel from the campaign metadata.
3. Reinitialize the service with a campaign-mode item.
4. Before switching channels, end or release any conflicting channel services.

