# Android Service Patterns

## Chat Pattern

```kotlin
// Chat flow: initialize the service, register a listener, log in, then fetch the UI.
val chatService = ZoomCCInterface.getZoomCCChatService()

val chatItem = ZoomCCItem(
    entryId = chatEntryId,
    sdkType = ZoomCCIInterfaceType.CHAT,
    serverType = CCServerType.CCServerWWW,
)
chatService.init(chatItem)

// Every callback below is a no-op placeholder; replace the ones your app needs.
val chatListener = object : ZoomCCChatListener {
    override fun onLoginStatus(status: IMStatus?) = Unit
    override fun onEngagementStart(engagementId: String) = Unit
    override fun onEngagementEnd(engagementId: String) = Unit
    override fun unreadMsgCountChanged(count: Int) = Unit
    override fun onClientEvent(event: ClientEvent) = Unit
    override fun onError(error: Int, detail: Long, description: String) = Unit
}
chatService.addListener(chatListener)

// The listener is already registered by the time login() is called.
chatService.login()
chatService.fetchUI()
```

## Video Pattern

```kotlin
// Video flow: initialize the service, set options, register a listener, then fetch the UI.
val videoService = ZoomCCInterface.getZoomCCVideoService()

val videoItem = ZoomCCItem(
    entryId = videoEntryId,
    sdkType = ZoomCCIInterfaceType.VIDEO,
    serverType = CCServerType.CCServerWWW,
)
videoService.init(videoItem)

// All options are applied before fetchUI() is called.
videoService.setVideoPreviewOption(VideoPreviewOption.ZmCCVideoPreviewOptionDefault)
videoService.setAutoJoinWhenVideoCreated(false)
videoService.setUseBackwardFacingCameraByDefault(false)

// NOTE(review): an empty body assumes ZoomCCVideoListener has no abstract members — confirm for your SDK version.
val videoListener = object : ZoomCCVideoListener {}
videoService.addListener(videoListener)

videoService.fetchUI()
```

## Scheduled Callback Pattern

```kotlin
// Scheduled callback flow: initialize the service, then fetch the UI.
val callbackService = ZoomCCInterface.getZoomCCScheduledCallbackService()

// This item is configured with apiKey rather than entryId.
val callbackItem = ZoomCCItem(
    apiKey = callbackApiKey,
    sdkType = ZoomCCIInterfaceType.SCHEDULED_CALLBACK,
    serverType = CCServerType.CCServerWWW,
)
callbackService.init(callbackItem)

callbackService.fetchUI()
```

## Cleanup Pattern

```kotlin
/**
 * Releases the chat, video, and scheduled-callback services, in that order,
 * and then delegates to the superclass.
 */
override fun onDestroy() {
    // Same values the services were initialized with: entry IDs for chat and video,
    // the API key for scheduled callback.
    val serviceKeys = listOf(chatEntryId, videoEntryId, callbackApiKey)
    for (key in serviceKeys) {
        ZoomCCInterface.releaseZoomCCService(key)
    }
    super.onDestroy()
}
```

