# Android Reference Map

Primary reference:
- https://marketplacefront.zoom.us/sdk/contact/android/index.html

## Core Types

- `ZoomCCInterface`
- `ZoomCCItem`
- `ZoomCCContext`
- `ZoomCCService`
- `ZoomCCChatService`
- `ZoomCCVideoService`
- `ZoomCCScheduledCallbackService`

## Listener Types

- `ZoomCCServiceListener`
- `ZoomCCChatListener`
- `ZoomCCVideoListener`

## Enums

- `ZoomCCIInterfaceType`
- `ClientEvent`
- `IMStatus`
- `CCServerType`
- `VideoPreviewOption`

## Common Methods

- SDK init/context:
  - `ZoomCCInterface.init(...)`
  - `ZoomCCInterface.setContext(...)`
- Service factory:
  - `getZoomCCChatService()`
  - `getZoomCCVideoService()`
  - `getZoomCCZVAService()`
  - `getZoomCCScheduledCallbackService()`
- Service lifecycle:
  - `init(item)`, `login()`, `logoff()`, `fetchUI()`
- Engagement control:
  - `endChat()`, `endVideo()`
- Release:
  - `releaseZoomCCService(key)`
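
A minimal sketch of how the lifecycle, engagement, and release methods above are sequenced for chat. The method names come from this list, and the call order follows the Android SDK lifecycle. The `ChatItem`, `ChatServiceLike`, `ChatSession`, `RecordingChatService`, and `LifecycleDemo` types are this sketch's own helpers; `ChatItem` stands in for the `ZoomCCItem` that `init(item)` takes. Check real signatures against the primary reference.

```java
import java.util.ArrayList;
import java.util.List;
import java.util.function.Consumer;

// Hypothetical stand-in for ZoomCCItem, which carries entryId for chat.
final class ChatItem {
    final String entryId;

    ChatItem(String entryId) {
        this.entryId = entryId;
    }
}

// Hypothetical stand-in for the SDK chat service.
interface ChatServiceLike {
    void init(ChatItem item);
    void login();
    void fetchUI();
    void endChat();
    void logoff();
}

// Hypothetical wrapper that keeps setup and teardown in one place.
final class ChatSession {
    private final ChatServiceLike service;
    private final String key;
    private final Consumer<String> release; // stands in for releaseZoomCCService(key)
    private boolean closed;

    ChatSession(ChatServiceLike service, String key, Consumer<String> release) {
        this.service = service;
        this.key = key;
        this.release = release;
    }

    // Setup order: init, then login, then fetchUI.
    void open(ChatItem item) {
        service.init(item);
        service.login();
        service.fetchUI();
    }

    // Teardown order: endChat, logoff, release. Repeat calls are ignored, and release
    // still runs if endChat() or logoff() throws.
    void close() {
        if (closed) {
            return;
        }
        closed = true;
        try {
            service.endChat();
            service.logoff();
        } finally {
            release.accept(key);
        }
    }
}

// Hypothetical fake that records calls so the order can be inspected.
final class RecordingChatService implements ChatServiceLike {
    final List<String> calls = new ArrayList<>();

    @Override public void init(ChatItem item) { calls.add("init"); }
    @Override public void login() { calls.add("login"); }
    @Override public void fetchUI() { calls.add("fetchUI"); }
    @Override public void endChat() { calls.add("endChat"); }
    @Override public void logoff() { calls.add("logoff"); }
}

final class LifecycleDemo {
    public static void main(String[] args) {
        RecordingChatService fake = new RecordingChatService();
        ChatSession session =
                new ChatSession(fake, "demo-key", k -> fake.calls.add("release:" + k));
        session.open(new ChatItem("demo-item"));
        session.close();
        session.close(); // no-op on the second call
        System.out.println(fake.calls);
        // prints [init, login, fetchUI, endChat, logoff, release:demo-key]
    }
}
```

Calling `endChat()` during teardown is a choice made for this sketch; end the engagement when needed. A video flow ends with `endVideo()`, and login is typically internal for it.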

## Deprecation Notes

- Review `deprecated.html` in each SDK version package.
- Keep runtime guards for enum/value additions and optional callbacks.
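
One way to apply those guards, sketched under the assumption that the app maps an SDK enum such as `IMStatus` onto its own enum by name. `AppStatus`, its values, `StatusListener`, `StatusDispatcher`, and `GuardDemo` are hypothetical and do not mirror the SDK's actual enum members or listener methods.

```java
// Hypothetical app-side enum; these values are not the SDK's members.
enum AppStatus {
    CONNECTED, DISCONNECTED, UNKNOWN;

    // Falls back to UNKNOWN instead of throwing, unlike Enum.valueOf().
    static AppStatus fromSdkName(String name) {
        for (AppStatus status : values()) {
            if (status.name().equals(name)) {
                return status;
            }
        }
        return UNKNOWN;
    }
}

// Hypothetical app-side listener.
interface StatusListener {
    void onStatus(AppStatus status);

    // Optional callback: the empty default lets implementers skip it.
    default void onUnrecognized(String rawName) {}
}

// Hypothetical dispatcher that tolerates a missing listener.
final class StatusDispatcher {
    static void dispatch(String rawName, StatusListener listener) {
        if (listener == null) {
            return; // nothing registered
        }
        AppStatus status = AppStatus.fromSdkName(rawName);
        if (status == AppStatus.UNKNOWN) {
            listener.onUnrecognized(rawName);
        }
        listener.onStatus(status);
    }
}

final class GuardDemo {
    public static void main(String[] args) {
        StatusDispatcher.dispatch("CONNECTED", System.out::println);   // prints CONNECTED
        StatusDispatcher.dispatch("ADDED_LATER", System.out::println); // prints UNKNOWN
        StatusDispatcher.dispatch("CONNECTED", null);                  // prints nothing
    }
}
```

Overriding `onUnrecognized` to log the raw name makes values added by an SDK upgrade visible without crashing the app.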

