# Android Common Issues

## SDK Works Inconsistently Across Screens

Cause:
- The SDK is initialized too late, so screens that open before initialization run without it.

Fix:
- Initialize the SDK in `Application.onCreate`, which runs before any activity is created.
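
A minimal sketch of why the symptom depends on navigation order. It models app startup in plain Java; `FakeSdk`, `screensWithoutSdk`, and the screen names are hypothetical stand-ins, not the Zoom SDK or Android API.

```java
import java.util.ArrayList;
import java.util.Arrays;
import java.util.List;

class InitOrderSketch {
    /** Hypothetical stand-in for the SDK entry point (not the real Zoom API). */
    static class FakeSdk {
        boolean initialized;

        void init() {
            initialized = true;
        }
    }

    /** Returns the screens that opened while the SDK was still uninitialized. */
    static List<String> screensWithoutSdk(boolean initInApplication, List<String> screens) {
        FakeSdk sdk = new FakeSdk();
        if (initInApplication) {
            sdk.init(); // Models Application.onCreate: runs before any screen.
        }
        List<String> broken = new ArrayList<>();
        for (String screen : screens) {
            // Models the bug: only the hypothetical "Support" screen initializes the SDK.
            if (!initInApplication && screen.equals("Support")) {
                sdk.init();
            }
            if (!sdk.initialized) {
                broken.add(screen);
            }
        }
        return broken;
    }

    public static void main(String[] args) {
        System.out.println(screensWithoutSdk(false, Arrays.asList("Orders", "Support"))); // [Orders]
        System.out.println(screensWithoutSdk(false, Arrays.asList("Support", "Orders"))); // []
        System.out.println(screensWithoutSdk(true, Arrays.asList("Orders", "Support")));  // []
    }
}
```

A custom `Application` subclass only runs if it is registered through `android:name` on the manifest's `<application>` element.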

## `NoClassDefFoundError` / viewBinding Errors

Cause:
- A dependency the SDK expects is missing from the build, or view binding is not configured.

Fix:
- Include every module and dependency that the SDK package requires.
- Check the build configuration, including view binding, against the current SDK release notes.
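
One way to narrow down a `NoClassDefFoundError` is to probe for required classes at startup. This is a sketch: `DependencyProbe` is a hypothetical helper, and the class list is an assumption to replace with the names from your stack trace.

```java
import java.util.ArrayList;
import java.util.Arrays;
import java.util.List;

/** Hypothetical diagnostic helper (not part of the Zoom SDK). */
class DependencyProbe {
    /** Returns the class names that cannot be loaded. */
    static List<String> findMissing(List<String> classNames) {
        ClassLoader loader = DependencyProbe.class.getClassLoader();
        List<String> missing = new ArrayList<>();
        for (String name : classNames) {
            try {
                // "false" loads the class without running its static initializers.
                Class.forName(name, false, loader);
            } catch (ClassNotFoundException | LinkageError e) {
                // NoClassDefFoundError is a subclass of LinkageError.
                missing.add(name);
            }
        }
        return missing;
    }

    public static void main(String[] args) {
        // Assumed list: replace with the classes named in your stack trace.
        List<String> required = Arrays.asList("androidx.viewbinding.ViewBinding");
        System.out.println("Missing: " + findMissing(required));
    }
}
```

Run the probe in a debug build, because code shrinking can rename or remove classes in release builds. View binding is enabled per module with `viewBinding = true` inside `android { buildFeatures { } }`.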

## Video/Chat UI Does Not Open

Cause:
- `ZoomCCItem` was created with the wrong identifier type for the channel.

Fix:
- Use `entryId` for chat, video, and ZVA (Zoom Virtual Agent).
- Use `apiKey` for scheduled callback and campaign.
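
The channel-to-identifier rule can be encoded as a check that fails loudly before a `ZoomCCItem` is built. A minimal sketch, assuming identifiers arrive in a string map; `Channel`, `selectIdentifier`, and the sample values are hypothetical and not part of the SDK.

```java
import java.util.HashMap;
import java.util.Map;

class IdentifierCheck {
    /** Hypothetical app-side enum mapping each channel to the identifier it needs. */
    enum Channel {
        CHAT("entryId"),
        VIDEO("entryId"),
        ZVA("entryId"),
        SCHEDULED_CALLBACK("apiKey"),
        CAMPAIGN("apiKey");

        final String requiredField;

        Channel(String requiredField) {
            this.requiredField = requiredField;
        }
    }

    /** Returns the identifier for the channel, or throws if it is absent or empty. */
    static String selectIdentifier(Channel channel, Map<String, String> config) {
        String value = config.get(channel.requiredField);
        if (value == null || value.isEmpty()) {
            throw new IllegalArgumentException(channel + " requires " + channel.requiredField);
        }
        return value;
    }

    public static void main(String[] args) {
        Map<String, String> config = new HashMap<>();
        config.put("entryId", "example-entry-id"); // Placeholder value.
        System.out.println(selectIdentifier(Channel.CHAT, config)); // example-entry-id
        try {
            selectIdentifier(Channel.CAMPAIGN, config);
        } catch (IllegalArgumentException e) {
            System.out.println(e.getMessage()); // CAMPAIGN requires apiKey
        }
    }
}
```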

## Events Not Firing

Cause:
- The listener was attached after the service launched, or it was removed too early.

Fix:
- Add listeners before calling `fetchUI`, and keep them attached for as long as you need events.
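
A minimal sketch of the ordering problem, where the listener is attached after service launch. Only the names `fetchUI` and `addListener` come from the SDK; `FakeService` and the `"opened"` event are hypothetical.

```java
import java.util.ArrayList;
import java.util.List;
import java.util.function.Consumer;

class ListenerOrderSketch {
    /** Hypothetical stand-in for an SDK service (not the real Zoom API). */
    static class FakeService {
        private final List<Consumer<String>> listeners = new ArrayList<>();

        void addListener(Consumer<String> listener) {
            listeners.add(listener);
        }

        /** In this stand-in, events reach only the listeners registered at call time. */
        void fetchUI() {
            for (Consumer<String> listener : listeners) {
                listener.accept("opened");
            }
        }
    }

    /** Returns the events a listener receives for the given registration order. */
    static List<String> receivedEvents(boolean listenFirst) {
        FakeService service = new FakeService();
        List<String> received = new ArrayList<>();
        if (listenFirst) {
            service.addListener(received::add);
            service.fetchUI();
        } else {
            service.fetchUI();
            service.addListener(received::add); // Too late: the event already fired.
        }
        return received;
    }

    public static void main(String[] args) {
        System.out.println(receivedEvents(true));  // [opened]
        System.out.println(receivedEvents(false)); // []
    }
}
```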

## Rejoin Link Opens Browser But Not App

Cause:
- The scheme or host of the rejoin link does not match the deep link the app declares.

Fix:
- Align the intent filters in the Android manifest (`android:scheme`, `android:host`) with the format of the generated rejoin URL.
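
A quick way to spot a mismatch is to compare a generated rejoin URL with the scheme and host declared in the intent filter. This sketch checks only those two fields, not port or path; `DeepLinkCheck` and the `exampleapp://rejoin` URL are hypothetical and do not represent Zoom's rejoin URL format.

```java
import java.net.URI;

/** Hypothetical helper (not part of the Zoom SDK or the Android framework). */
class DeepLinkCheck {
    /** True if the URL's scheme and host equal the values declared in the filter. */
    static boolean matches(String url, String filterScheme, String filterHost) {
        URI uri = URI.create(url);
        // Case-sensitive comparison, as in Android's intent filter matching.
        return filterScheme.equals(uri.getScheme()) && filterHost.equals(uri.getHost());
    }

    public static void main(String[] args) {
        String url = "exampleapp://rejoin?id=123"; // Placeholder URL.
        System.out.println(matches(url, "exampleapp", "rejoin"));  // true
        System.out.println(matches(url, "https", "rejoin"));       // false: scheme differs
        System.out.println(matches(url, "exampleapp", "support")); // false: host differs
    }
}
```

On a device, `adb shell am start -a android.intent.action.VIEW -d "<rejoin-url>"` shows whether the link resolves to the app.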

