# Contact Center Architecture and Lifecycle

This document defines a stable architecture pattern that works across Contact Center app, web, and mobile integrations.

## Architecture Layers

1. Integration Surface
   - Zoom Contact Center App (webview embedded in the Zoom client).
   - Web SDK/Campaign SDK on external sites.
   - Android/iOS native SDK.

2. Engagement State Layer
   - Current `engagementId`.
   - Engagement status (`start`, `hold`, `resume`, `end`).
   - Engagement-scoped draft data.

3. Channel Service Layer
   - Chat.
   - Video.
   - Zoom Virtual Agent (ZVA).
   - Scheduled Callback.

4. Persistence Layer
   - Transient per-engagement state cache (frontend local storage or backend session store).
   - Optional backend persistence for long-running workflows and compliance logging.
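
One way to keep the state and persistence layers separate is to put a small store interface between them. This is a minimal sketch: `engagementId` and the status values come from the layers above, while `EngagementState`, `EngagementStore`, `MemoryStore`, and the string-map draft shape are hypothetical names, not SDK types.

```typescript
// Status values listed in the Engagement State Layer.
type EngagementStatus = "start" | "hold" | "resume" | "end";

// Hypothetical state record; the draft shape is an assumption.
interface EngagementState {
  engagementId: string;
  status: EngagementStatus;
  draft: Record<string, string>;
}

// Hypothetical persistence boundary, keyed by engagementId.
interface EngagementStore {
  load(engagementId: string): EngagementState | undefined;
  save(state: EngagementState): void;
  remove(engagementId: string): void;
}

// In-memory stand-in for local storage or a backend session store.
class MemoryStore implements EngagementStore {
  private readonly items = new Map<string, string>();

  load(engagementId: string): EngagementState | undefined {
    const raw = this.items.get(engagementId);
    return raw === undefined ? undefined : (JSON.parse(raw) as EngagementState);
  }

  save(state: EngagementState): void {
    // Serialize so later mutations by the caller do not change the stored copy.
    this.items.set(state.engagementId, JSON.stringify(state));
  }

  remove(engagementId: string): void {
    this.items.delete(engagementId);
  }
}
```

Code that depends only on `EngagementStore` can switch between frontend and backend storage without changing the state layer.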

## Canonical Lifecycle

1. Initialize the SDK or app context.
2. Determine the active engagement context.
3. Build and initialize the channel service or client.
4. Register callbacks before launching the UI so early events are not missed.
5. Start the channel view.
6. Process status and context events.
7. End the engagement and clean up.
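
The ordering of these steps can be sketched against a platform-neutral adapter. `PlatformAdapter`, `ChannelClient`, and all of their methods are hypothetical placeholders for the app, web, or mobile SDK calls, and they are synchronous here only for brevity.

```typescript
// Hypothetical wrapper around one channel service or client.
interface ChannelClient {
  onStatus(handler: (value: string) => void): void;
  startView(): void;
  dispose(): void;
}

// Hypothetical per-platform adapter; real SDK calls may be asynchronous.
interface PlatformAdapter {
  initContext(): void;
  activeEngagementId(): string;
  createClient(engagementId: string): ChannelClient;
}

function runLifecycle(
  adapter: PlatformAdapter,
  handleStatus: (engagementId: string, value: string) => void,
): void {
  adapter.initContext(); // Step 1
  const engagementId = adapter.activeEngagementId(); // Step 2
  const client = adapter.createClient(engagementId); // Step 3

  let disposed = false;
  // Step 4: subscribe before the view starts.
  client.onStatus((value) => {
    if (disposed) return; // Ignore events that arrive after cleanup.
    handleStatus(engagementId, value); // Step 6
    if (value === "end") {
      disposed = true;
      client.dispose(); // Step 7
    }
  });

  client.startView(); // Step 5
}
```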

## Context-Switching Contract

- Treat `engagementId` as the primary state key.
- For messaging channels, never assume that only one engagement is in memory at a time.
- Restore the matching state on every engagement context change.
- Clear or archive engagement state only after the end-state logic has completed.
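
A minimal sketch of this contract, assuming a hypothetical `EngagementContexts` class, a `DraftState` with a single `notes` field, and a caller-supplied `finalize` callback that stands in for the end-state logic:

```typescript
// Hypothetical engagement-scoped draft data.
interface DraftState {
  notes: string;
}

class EngagementContexts {
  // Several engagements can be live at once, keyed by engagementId.
  private readonly live = new Map<string, DraftState>();
  readonly archived = new Map<string, DraftState>();

  // Call on each context change: restores existing state or creates it.
  switchTo(engagementId: string): DraftState {
    let state = this.live.get(engagementId);
    if (state === undefined) {
      state = { notes: "" };
      this.live.set(engagementId, state);
    }
    return state;
  }

  isLive(engagementId: string): boolean {
    return this.live.has(engagementId);
  }

  // Archives only after finalize returns; if it throws, the state stays live.
  finish(engagementId: string, finalize: (state: DraftState) => void): void {
    const state = this.live.get(engagementId);
    if (state === undefined) return; // Unknown or already finished.
    finalize(state);
    this.archived.set(engagementId, state);
    this.live.delete(engagementId);
  }
}
```

Running `finalize` first means a failed wrap-up can be retried without losing the draft.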

## Event-Driven Contract

- Rely on event subscriptions; do not use polling as the primary strategy.
- Subscribe before launching the channel UI, and keep handlers idempotent.
- Handle out-of-order or repeated events without corrupting engagement state.

## Campaign Mode Pattern

1. Fetch campaigns with the campaign API key.
2. Pick a channel from `translatedCampaignChannels`.
3. Create the channel item with `useCampaignMode=true`.
4. Launch the service UI.
5. Release conflicting channel services when switching channels.

## Security and Identity

- In Contact Center app scenarios, refresh user and session identity explicitly (`authorize`, `getAppContext`).
- For progressive web app (PWA) flows, do not depend on the `x-zoom-app-context` header.
- Keep OAuth handling and app context decryption on the backend where possible.
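
A minimal backend sketch of these rules, assuming the frontend sends the `getAppContext` result in a hypothetical `appContext` body field. `IncomingRequest`, `Identity`, and `decryptContext` are also hypothetical; the decryption and expiry checks themselves are not shown.

```typescript
// Hypothetical request shape; header names are assumed to be lowercased.
interface IncomingRequest {
  headers: Record<string, string | undefined>;
  body?: { appContext?: string };
}

// Result of decrypting the app context (only the `uid` field is shown).
interface Identity {
  uid: string;
}

function resolveIdentity(
  req: IncomingRequest,
  // Assumed to throw on invalid or expired input.
  decryptContext: (token: string) => Identity,
): Identity | undefined {
  // Prefer the explicitly sent context; the header is only an optional fallback.
  const token = req.body?.appContext ?? req.headers["x-zoom-app-context"];
  if (!token) return undefined;

  try {
    return decryptContext(token);
  } catch {
    return undefined; // Treat any decryption failure as unauthenticated.
  }
}
```

When the result is `undefined`, the backend can reject the request and the frontend can refresh identity through `authorize` or `getAppContext`.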

