# Contact Center iOS 5-Minute Preflight Runbook

Run these checks before you start deep debugging.

## Skill Doc Standard Note

- The skill entrypoint is `SKILL.md`.
- This runbook is a recommended operational convention, not a required skill file.
- SDK/API names can drift between versions; validate current names against the official docs and `raw-docs/` before release.

## 1) Confirm Integration Surface

- Confirm the target channel and the integration mode for iOS.
- Identify which path you are on: the Contact Center app path and the web embed path have different lifecycle rules.
- For mobile SDKs, verify the native service lifecycle and the order in which listeners are registered.

## 2) Confirm Required Credentials

- `entryId` is required for chat, video, and ZVA (Zoom Virtual Agent) entry points.
- `apiKey` is required for scheduled callback and campaign/tag use cases.
- If you need in-client app behavior, verify the Zoom App credentials and required scopes.
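
A minimal sketch of the `entryId`/`apiKey` rule as a startup check. `UseCase`, `Credentials`, and `missingCredential` are hypothetical app-side names, not SDK types, and the check only detects absent or blank values, not invalid ones.

```swift
import Foundation

/// Hypothetical app-side list of use cases (not an SDK type).
enum UseCase {
    case chat, video, zva, scheduledCallback, campaign
}

/// Hypothetical container for values loaded from app configuration.
struct Credentials {
    var entryId: String?
    var apiKey: String?
}

/// Returns the name of the credential the use case needs but lacks,
/// or nil when the required value is present and not blank.
func missingCredential(for useCase: UseCase, in credentials: Credentials) -> String? {
    func isBlank(_ value: String?) -> Bool {
        (value ?? "").trimmingCharacters(in: .whitespacesAndNewlines).isEmpty
    }

    switch useCase {
    case .chat, .video, .zva:
        return isBlank(credentials.entryId) ? "entryId" : nil
    case .scheduledCallback, .campaign:
        return isBlank(credentials.apiKey) ? "apiKey" : nil
    }
}
```

Calling this before SDK setup turns a missing value into a named configuration error instead of a UI that does not open.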

## 3) Confirm Lifecycle Order

1. Initialize the SDK context early.
2. Get the channel service and register listeners/delegates before calling any action on it.
3. Authenticate (log in) where the channel requires it.
4. Start or fetch the channel UI, then handle engagement status transitions.
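
One way to catch ordering mistakes is a small guard that records each step and rejects any step whose predecessors have not run. This is a sketch; `LifecycleStep`, `OutOfOrderError`, and `LifecycleGuard` are hypothetical app-side helpers that make no SDK calls.

```swift
/// Hypothetical app-side model of the four steps, in required order.
enum LifecycleStep: Int, CaseIterable {
    case initializeContext, registerListeners, login, startUI
}

/// Hypothetical error listing the steps that should have run first.
struct OutOfOrderError: Error, Equatable {
    let step: LifecycleStep
    let missing: [LifecycleStep]
}

/// Hypothetical helper that tracks which steps have run.
struct LifecycleGuard {
    let requiresLogin: Bool
    private var completed: Set<LifecycleStep> = []

    init(requiresLogin: Bool) {
        self.requiresLogin = requiresLogin
    }

    /// Records `step`, or throws if an earlier required step is missing.
    /// Login counts as a prerequisite only when the channel requires it.
    mutating func record(_ step: LifecycleStep) throws {
        let missing = LifecycleStep.allCases.filter { earlier in
            earlier.rawValue < step.rawValue
                && (earlier != .login || requiresLogin)
                && !completed.contains(earlier)
        }
        guard missing.isEmpty else {
            throw OutOfOrderError(step: step, missing: missing)
        }
        completed.insert(step)
    }
}
```

If a step completes asynchronously, record it once it has succeeded rather than at the call site, so a premature `startUI` is still rejected.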

## 4) Confirm Event/State Handling

- Track state by `engagementId`; do not assume there is only ever one engagement.
- Handle context-switch events without losing draft or chat workflow state.
- Keep service/channel state isolated per active engagement.
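
A minimal sketch of per-engagement state, assuming your listeners receive an `engagementId` with each event and call the store from a single thread. `EngagementState`, its fields, and `EngagementStore` are hypothetical app-side names.

```swift
/// Hypothetical app-side state kept for one engagement.
struct EngagementState: Equatable {
    var draft = ""
    var workflowStep = 0
}

/// Hypothetical store keyed by engagementId. Assumes single-thread access.
final class EngagementStore {
    private var states: [String: EngagementState] = [:]
    private(set) var activeId: String?

    /// Makes an engagement active, creating state only on first sight.
    /// Other engagements keep their drafts.
    func switchTo(_ engagementId: String) {
        if states[engagementId] == nil {
            states[engagementId] = EngagementState()
        }
        activeId = engagementId
    }

    /// Applies a change to one engagement. Unknown or ended IDs are ignored.
    func update(_ engagementId: String, _ change: (inout EngagementState) -> Void) {
        guard var state = states[engagementId] else { return }
        change(&state)
        states[engagementId] = state
    }

    func state(for engagementId: String) -> EngagementState? {
        states[engagementId]
    }

    /// Drops state for an ended engagement and clears it if it was active.
    func end(_ engagementId: String) {
        states[engagementId] = nil
        if activeId == engagementId { activeId = nil }
    }
}
```

Updates take an explicit ID instead of writing to the active engagement, so an event that arrives just after a switch still lands on the engagement it belongs to.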

## 5) Confirm Cleanup + Upgrade Posture

- End the channel session and release service resources cleanly.
- Forward iOS app lifecycle callbacks to the SDK.
- Re-check the release notes for renamed or deprecated methods before upgrading.
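
The cleanup and forwarding steps can be sketched behind a thin adapter. `AppLifecycleEvent`, `ChannelSession`, its methods, and `SessionCoordinator` are hypothetical; map them to the real SDK calls for your version. The sketch assumes `endSession()` finishes synchronously.

```swift
/// Hypothetical app-side lifecycle events to forward.
enum AppLifecycleEvent {
    case didBecomeActive, willResignActive, didEnterBackground, willEnterForeground
}

/// Hypothetical adapter over the SDK channel service (not an SDK protocol).
protocol ChannelSession: AnyObject {
    func handle(_ event: AppLifecycleEvent)
    func endSession()
    func removeListener()
    func releaseResources()
}

/// Hypothetical owner of one live session.
final class SessionCoordinator {
    private var session: ChannelSession?

    init(session: ChannelSession) {
        self.session = session
    }

    /// Forwards an event while a session is live; does nothing after teardown.
    func forward(_ event: AppLifecycleEvent) {
        session?.handle(event)
    }

    /// Ends the session once. Assumes endSession() is synchronous, so the
    /// listener is still attached when the end event is delivered.
    func tearDown() {
        guard let current = session else { return }
        session = nil
        current.endSession()
        current.removeListener()
        current.releaseResources()
    }
}
```

Call `forward(_:)` from UIKit hooks such as `sceneDidEnterBackground(_:)`. If the end call is asynchronous, move listener removal and release into the end callback. Keeping SDK calls inside one adapter also confines renamed methods to a single file during upgrades.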

## 6) Quick Probes

- Engagement context/status APIs return valid values.
- The start/end flow completes end-to-end at least once for the target channel.
- Listener callbacks fire on switch and end events and leave no stale state behind.
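
A sketch of the start/end and listener probes, assuming you log each listener callback during one manual run that ends every engagement it starts. `EngagementEvent` and `probeFailures` are hypothetical names; translate real SDK callbacks into these cases.

```swift
/// Hypothetical log entry; each case carries an engagementId.
enum EngagementEvent {
    case started(String)
    case switched(String)
    case ended(String)
}

/// Replays a callback log and returns one message per detected problem.
func probeFailures(_ events: [EngagementEvent]) -> [String] {
    guard !events.isEmpty else { return ["no callbacks fired"] }
    var openIds = Set<String>()
    var failures: [String] = []

    for event in events {
        switch event {
        case .started(let id):
            if id.isEmpty { failures.append("empty engagementId") } else { openIds.insert(id) }
        case .switched(let id):
            // A switch target must have started and not yet ended.
            if !openIds.contains(id) { failures.append("switch to unknown or ended \(id)") }
        case .ended(let id):
            if openIds.remove(id) == nil { failures.append("end without start for \(id)") }
        }
    }

    // Anything still open never received its end callback.
    failures += openIds.sorted().map { "no end event for \($0)" }
    return failures
}
```

An empty result means the logged callbacks are consistent with each other; it does not validate the values returned by the context/status APIs.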

## 7) Fast Decision Tree

- UI does not open -> invalid `entryId`/`apiKey`, or a missing step in the init/listener sequence.
- Events missing -> listener registered too late or detached unexpectedly.
- Rejoin/resume fails -> lifecycle callbacks not forwarded, or a deep-link/URL scheme config mismatch.
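
For the scheme mismatch branch, a minimal sketch that checks whether a rejoin URL uses a custom scheme declared in `Info.plist`. `CFBundleURLTypes` and `CFBundleURLSchemes` are standard Apple keys; `isSchemeRegistered` is a hypothetical helper, and the check assumes a custom scheme rather than a universal link.

```swift
import Foundation

/// Hypothetical helper: true when the URL's scheme appears under
/// CFBundleURLTypes > CFBundleURLSchemes. Assumes a custom URL scheme.
func isSchemeRegistered(for url: URL, in info: [String: Any]) -> Bool {
    guard let scheme = url.scheme?.lowercased() else { return false }
    let urlTypes = (info["CFBundleURLTypes"] as? [[String: Any]]) ?? []
    let schemes: [String] = urlTypes
        .compactMap { $0["CFBundleURLSchemes"] as? [String] }
        .flatMap { $0 }
    // URL schemes are case-insensitive, so compare lowercased values.
    return schemes.contains { $0.lowercased() == scheme }
}
```

In the app, pass `Bundle.main.infoDictionary ?? [:]` as `info`. If the scheme is registered and rejoin still fails, check lifecycle callback forwarding next.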

## 8) Source Checkpoints

### Official docs

- https://developers.zoom.us/docs/contact-center/ios/
- https://marketplacefront.zoom.us/sdk/contact/ios/index.html

### Raw docs in repo

- `raw-docs/developers.zoom.us/docs/contact-center/ios/`
- `raw-docs/marketplacefront.zoom.us/sdk/contact/ios/`
