---
name: contact-center/ios
description: "Zoom Contact Center SDK for iOS. Use for native iOS chat/video/ZVA/scheduled callback integrations, app lifecycle bridging, rejoin flow, and callback handling."
user-invocable: false
triggers:
  - "contact center ios"
  - "zcc ios"
  - "zoomccinterface ios"
  - "handleRejoinVideoOpenURL"
  - "zoomccservicedelegate"
  - "scheduled callback ios"
---

# Zoom Contact Center SDK - iOS

Official docs:
- https://developers.zoom.us/docs/contact-center/ios/
- https://marketplacefront.zoom.us/sdk/contact/ios/index.html

## Quick Links

1. [concepts/sdk-lifecycle.md](concepts/sdk-lifecycle.md)
2. [examples/service-patterns.md](examples/service-patterns.md)
3. [references/ios-reference-map.md](references/ios-reference-map.md)
4. [troubleshooting/common-issues.md](troubleshooting/common-issues.md)

## SDK Surface Summary

- Manager: `ZoomCCInterface.sharedInstance()`
- Context: `ZoomCCContext`
- Items: `ZoomCCItem`
- Services:
  - `chatService`
  - `zvaService`
  - `videoService`
  - `scheduledCallbackService`
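
One way to keep these four services organized in app code is to route each item to the service for its channel. This is a minimal sketch, not the SDK API: `Channel`, `ItemConfig`, `ChannelService`, `RecordingService`, `ServiceRouter`, and their methods are hypothetical stand-ins. Only the four service names come from the summary above.

```swift
/// Hypothetical app-side channel list; raw values are the SDK service names.
enum Channel: String, CaseIterable {
    case chat = "chatService"
    case zva = "zvaService"
    case video = "videoService"
    case scheduledCallback = "scheduledCallbackService"
}

/// Hypothetical stand-in for `ZoomCCItem`; the real fields may differ.
struct ItemConfig {
    let channel: Channel
    let identifier: String
}

/// Hypothetical wrapper protocol that each real SDK service would sit behind.
protocol ChannelService: AnyObject {
    func start(with item: ItemConfig)
}

/// Fake service that records the identifiers it was started with.
final class RecordingService: ChannelService {
    private(set) var started: [String] = []

    func start(with item: ItemConfig) {
        started.append(item.identifier)
    }
}

/// Hypothetical router: sends an item to the service registered for its channel.
struct ServiceRouter {
    let services: [Channel: ChannelService]

    /// Returns false when no service is registered for the item's channel.
    func route(_ item: ItemConfig) -> Bool {
        guard let service = services[item.channel] else { return false }
        service.start(with: item)
        return true
    }
}

let chat = RecordingService()
let router = ServiceRouter(services: [.chat: chat])
// "chat-entry" and "video-entry" are placeholder identifiers.
let chatRouted = router.route(ItemConfig(channel: .chat, identifier: "chat-entry"))
let videoRouted = router.route(ItemConfig(channel: .video, identifier: "video-entry"))
print(chatRouted, videoRouted) // prints "true false"
```

Wrapping each service behind a small protocol lets the routing logic be tested without linking the SDK.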

## Hard Guardrails

- Set `ZoomCCContext` before starting any channel operation.
- Forward app lifecycle events to the SDK (`appDidBecomeActive`, `appDidEnterBackgroud`, `appWillResignActive`, `appWillTerminate`).
- Initialize each channel with a `ZoomCCItem`.
- Route rejoin URLs (`handleRejoinVideoOpenURL`) through the video service path.
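
These guardrails can be enforced in one app-side gate. This is a minimal sketch, not the SDK API: `ContactCenterBridge`, `rejoinVideo(from:)`, `ContactCenterGate`, `LifecycleEvent`, `GateError`, `FakeBridge`, and the `example-rejoin` URL scheme are hypothetical. The four lifecycle method names come from this file.

```swift
import Foundation

/// Hypothetical app-side wrapper around the SDK.
protocol ContactCenterBridge: AnyObject {
    func appDidBecomeActive()
    func appDidEnterBackgroud() // spelling matches the name listed in the guardrails
    func appWillResignActive()
    func appWillTerminate()
    func rejoinVideo(from url: URL) -> Bool // app-side helper for the video service path
}

enum LifecycleEvent {
    case didBecomeActive, didEnterBackground, willResignActive, willTerminate
}

enum GateError: Error {
    case contextNotSet
}

/// Hypothetical gate that applies the guardrails before calls reach the SDK.
final class ContactCenterGate {
    private let bridge: ContactCenterBridge
    private let rejoinScheme: String
    private var contextIsSet = false
    private(set) var openedItems: [String] = []

    init(bridge: ContactCenterBridge, rejoinScheme: String) {
        self.bridge = bridge
        self.rejoinScheme = rejoinScheme.lowercased()
    }

    /// Call once the real `ZoomCCContext` has been set.
    func markContextSet() { contextIsSet = true }

    /// Refuses to open a channel until the context is set.
    /// `item` is a placeholder for a `ZoomCCItem`.
    func openChannel(item: String) throws {
        guard contextIsSet else { throw GateError.contextNotSet }
        openedItems.append(item)
    }

    /// The exhaustive switch makes the compiler flag any unforwarded event.
    func forward(_ event: LifecycleEvent) {
        switch event {
        case .didBecomeActive: bridge.appDidBecomeActive()
        case .didEnterBackground: bridge.appDidEnterBackgroud()
        case .willResignActive: bridge.appWillResignActive()
        case .willTerminate: bridge.appWillTerminate()
        }
    }

    /// Passes only URLs with the rejoin scheme to the video path.
    func handleOpen(_ url: URL) -> Bool {
        guard url.scheme?.lowercased() == rejoinScheme else { return false }
        return bridge.rejoinVideo(from: url)
    }
}

/// Fake bridge that records which calls were forwarded.
final class FakeBridge: ContactCenterBridge {
    private(set) var calls: [String] = []
    func appDidBecomeActive() { calls.append("active") }
    func appDidEnterBackgroud() { calls.append("background") }
    func appWillResignActive() { calls.append("resign") }
    func appWillTerminate() { calls.append("terminate") }
    func rejoinVideo(from url: URL) -> Bool {
        calls.append("rejoin")
        return true
    }
}

let bridge = FakeBridge()
let gate = ContactCenterGate(bridge: bridge, rejoinScheme: "example-rejoin") // placeholder scheme
gate.forward(.didBecomeActive)
gate.forward(.willResignActive)
print(bridge.calls) // prints ["active", "resign"]
```

In a real app, `forward(_:)` would be called from the matching app delegate callbacks, and `handleOpen(_:)` from the open-URL callback. The real `rejoinVideo(from:)` would call the video service rejoin API with a prepared `ZoomCCItem` and push the returned view controller in the completion block.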

## Common Chains

- Contact Center apps in Zoom client: [../../zoom-apps-sdk/SKILL.md](../../zoom-apps-sdk/SKILL.md)
- OAuth and identity: [../../oauth/SKILL.md](../../oauth/SKILL.md)

## Operations

- [RUNBOOK.md](RUNBOOK.md) - 5-minute preflight and debugging checklist.
