# iOS SDK Lifecycle

## Context Initialization

1. Create a `ZoomCCContext`.
2. Configure the user name, the cache folder, and any optional share settings.
3. Set the context on `ZoomCCInterface.sharedInstance()`.
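
A minimal sketch of these steps, using hypothetical stand-ins rather than the SDK. `ContextSketch`, `InterfaceSketch`, `configureContext`, and the `ContactCenter` folder name are hypothetical; the `userName`, `cacheFolder`, and `context` properties match the SDK's.

```swift
import Foundation

// Hypothetical stand-in for ZoomCCContext.
struct ContextSketch {
    var userName: String
    var cacheFolder: String
}

// Hypothetical stand-in for ZoomCCInterface.sharedInstance().
final class InterfaceSketch {
    var context: ContextSketch?
}

// Hypothetical helper: creates the cache folder, then sets the context.
func configureContext(on interface: InterfaceSketch, userName: String, parentFolder: URL) throws {
    // "ContactCenter" is an example folder name.
    let folder = parentFolder.appendingPathComponent("ContactCenter", isDirectory: true)
    try FileManager.default.createDirectory(at: folder, withIntermediateDirectories: true)
    interface.context = ContextSketch(userName: userName, cacheFolder: folder.path)
}

let interface = InterfaceSketch()
try configureContext(on: interface, userName: "Guest",
                     parentFolder: FileManager.default.temporaryDirectory)
```

The sketch creates the folder first so the context never points at a missing path. It uses the temporary directory only to stay self-contained; the iOS service patterns example passes the documents directory.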

## Service Initialization Pattern

1. Build a `ZoomCCItem`.
2. Select the channel type:
   - `.chat`
   - `.video`
   - `.ZVA`
   - `.scheduledCallback`
3. Populate `entryId` or `apiKey`, depending on the channel.
4. Get the service instance for that channel.
5. Set the service delegate.
6. Call `initialize(with:)`.
7. Call `login()` if the flow requires it.
8. Call `fetchUI` and push the returned view controller.
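
The call order can be sketched with hypothetical stand-ins. Every `...Sketch` type, `makeItem`, and `start` are hypothetical. `.scheduledCallback` uses `apiKey` while the other channels use `entryId`.

```swift
// Hypothetical stand-ins for the SDK channel type and ZoomCCItem.
enum ChannelSketch { case chat, video, ZVA, scheduledCallback }

struct ItemSketch {
    let sdkType: ChannelSketch
    var entryId: String?
    var apiKey: String?
}

// Scheduled callback uses apiKey; chat, video, and ZVA use entryId.
func makeItem(channel: ChannelSketch, identifier: String) -> ItemSketch {
    switch channel {
    case .chat, .video, .ZVA:
        return ItemSketch(sdkType: channel, entryId: identifier)
    case .scheduledCallback:
        return ItemSketch(sdkType: channel, apiKey: identifier)
    }
}

protocol ServiceDelegateSketch: AnyObject {}
final class ListenerSketch: ServiceDelegateSketch {}
struct ScreenSketch { let title: String } // stands in for a view controller

// Hypothetical service that only records the order of calls.
final class ServiceSketch {
    weak var delegate: ServiceDelegateSketch?
    private(set) var calls: [String] = []

    func initialize(with item: ItemSketch) { calls.append("initialize") }
    func login() { calls.append("login") }
    func fetchUI(_ completion: (ScreenSketch?) -> Void) {
        calls.append("fetchUI")
        completion(ScreenSketch(title: "engagement"))
    }
}

// Hypothetical helper covering steps 5 through 8.
func start(_ service: ServiceSketch, item: ItemSketch, delegate: ServiceDelegateSketch,
           needsLogin: Bool, push: (ScreenSketch) -> Void) {
    service.delegate = delegate
    service.initialize(with: item)
    if needsLogin { service.login() }
    service.fetchUI { screen in
        if let screen = screen { push(screen) }
    }
}

let listener = ListenerSketch() // kept alive here because the delegate is weak
let service = ServiceSketch()
var pushed: [String] = []
start(service, item: makeItem(channel: .chat, identifier: "example-entry-id"),
      delegate: listener, needsLogin: true) { pushed.append($0.title) }
```

Setting the delegate before `initialize(with:)` means a listener is already attached if initialization or login reports an event.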

## Lifecycle Bridging

Forward each of these app delegate callbacks to the matching SDK method:

- `applicationDidBecomeActive` -> `appDidBecomeActive`
- `applicationWillResignActive` -> `appWillResignActive`
- `applicationDidEnterBackground` -> `appDidEnterBackgroud`
- `applicationWillTerminate` -> `appWillTerminate`
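
A minimal sketch of the forwarding. `LifecycleReceiver`, `AppDelegateSketch`, and `RecorderSketch` are hypothetical, and the method names keep the spelling listed above, including `appDidEnterBackgroud`.

```swift
// Hypothetical protocol standing in for ZoomCCInterface, which receives the lifecycle events.
protocol LifecycleReceiver: AnyObject {
    func appDidBecomeActive()
    func appWillResignActive()
    func appDidEnterBackgroud()
    func appWillTerminate()
}

// Hypothetical app delegate. The UIApplication parameter that the real
// UIApplicationDelegate methods take is omitted to avoid importing UIKit.
final class AppDelegateSketch {
    private let sdk: LifecycleReceiver
    init(sdk: LifecycleReceiver) { self.sdk = sdk }

    func applicationDidBecomeActive() { sdk.appDidBecomeActive() }
    func applicationWillResignActive() { sdk.appWillResignActive() }
    func applicationDidEnterBackground() { sdk.appDidEnterBackgroud() }
    func applicationWillTerminate() { sdk.appWillTerminate() }
}

// Hypothetical receiver that records each forwarded event.
final class RecorderSketch: LifecycleReceiver {
    private(set) var events: [String] = []
    func appDidBecomeActive() { events.append("active") }
    func appWillResignActive() { events.append("resign") }
    func appDidEnterBackgroud() { events.append("background") }
    func appWillTerminate() { events.append("terminate") }
}

let recorder = RecorderSketch()
let appDelegate = AppDelegateSketch(sdk: recorder)
appDelegate.applicationDidBecomeActive()
appDelegate.applicationWillResignActive()
appDelegate.applicationDidEnterBackground()
appDelegate.applicationWillTerminate()
```

In an app that adopts scenes, UIKit delivers the active, resign, and background transitions to the scene delegate instead, so those three calls would be forwarded from there.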

## Rejoin Flow

1. Configure the app URL scheme and the admin rejoin URL.
2. Forward the `open url` callback (`application(_:open:options:)` in the app delegate) to your rejoin handler.
3. Call the video service rejoin API with a prepared `ZoomCCItem`.
4. Push the returned view controller in the completion block.
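
One way to structure the rejoin handler, sketched with hypothetical stand-ins. The `example-app` scheme, the `...Sketch` types, and `handleOpenURL` are placeholders, not the SDK's API. The rejoin method mirrors the SDK's `handleRejoinVideoOpenURL:item:videoDelegate:complete:`.

```swift
import Foundation

struct ItemSketch { let entryId: String }  // hypothetical stand-in for ZoomCCItem
struct ScreenSketch { let title: String }  // stands in for a view controller
final class DelegateSketch {}              // stands in for the video delegate

// Hypothetical video service; mirrors handleRejoinVideoOpenURL:item:videoDelegate:complete:.
final class VideoServiceSketch {
    private(set) var rejoinedURL: URL?

    func handleRejoinVideoOpenURL(_ url: URL, item: ItemSketch, videoDelegate: DelegateSketch,
                                  complete: (ScreenSketch?) -> Void) {
        rejoinedURL = url
        complete(ScreenSketch(title: "video"))
    }
}

// Hypothetical handler. Returns false for URLs outside the rejoin scheme
// so the caller can route them elsewhere.
func handleOpenURL(_ url: URL, service: VideoServiceSketch, item: ItemSketch,
                   delegate: DelegateSketch, push: (ScreenSketch) -> Void) -> Bool {
    // "example-app" is a placeholder scheme; URL schemes are case-insensitive.
    guard url.scheme?.lowercased() == "example-app" else { return false }
    service.handleRejoinVideoOpenURL(url, item: item, videoDelegate: delegate) { screen in
        // Push only when the service returned a screen.
        if let screen = screen { push(screen) }
    }
    return true
}

let videoService = VideoServiceSketch()
var pushed: [String] = []
let handled = handleOpenURL(URL(string: "example-app://rejoin")!,
                            service: videoService,
                            item: ItemSketch(entryId: "example-entry-id"),
                            delegate: DelegateSketch()) {
    pushed.append($0.title)
}
```

The Boolean result mirrors what `application(_:open:options:)` returns. UIKit navigation must run on the main thread, so dispatch the push there if the SDK completes on another queue.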

## Cleanup

- End the engagement with the service-specific method:
  - `endChat`
  - `endVideo`
  - `endScheduledCallback`
- Call the service's `logout` or uninitialize method when your flow design requires it.
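
A minimal cleanup sketch that ends the engagement before logging out. `EngagementSketch`, `ServicesSketch`, and `cleanUp` are hypothetical, and the stand-in collapses the separate SDK services into one recorder.

```swift
// Hypothetical list of engagements that have an end method.
enum EngagementSketch { case chat, video, scheduledCallback }

// Hypothetical stand-in for the SDK services.
final class ServicesSketch {
    private(set) var calls: [String] = []
    func endChat() { calls.append("endChat") }
    func endVideo() { calls.append("endVideo") }
    func endScheduledCallback() { calls.append("endScheduledCallback") }
    func logout() { calls.append("logout") }
}

// Hypothetical helper: end the engagement, then log out if asked.
func cleanUp(_ engagement: EngagementSketch, services: ServicesSketch, logOut: Bool) {
    switch engagement {
    case .chat: services.endChat()
    case .video: services.endVideo()
    case .scheduledCallback: services.endScheduledCallback()
    }
    if logOut { services.logout() }
}

let services = ServicesSketch()
cleanUp(.video, services: services, logOut: true)
```

Keeping `logOut` as a flag leaves the choice to the flow, for example when the user may start another engagement right away.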

