# iOS Service Patterns

## Context Setup

```swift
let context = ZoomCCContext()
context.cacheFolder = NSSearchPathForDirectoriesInDomains(.documentDirectory, .userDomainMask, true).first!
context.userName = userName
context.domainType = .US01
ZoomCCInterface.sharedInstance().context = context
```

## Chat Pattern

```swift
// Describe the chat entry point to open.
let item = ZoomCCItem()
item.sdkType = .chat
item.entryId = chatEntryId

let chat = ZoomCCInterface.sharedInstance().chatService()
chat.chatDelegate = self
// Initialize and log in only while the service is still in its initial state.
if chat.status == .initial {
    chat.initialize(with: item)
    chat.login()
}
// Capture self weakly so this controller is not kept alive if the service holds on to the callback.
chat.fetchUI { [weak self] vc in
    guard let vc else { return }
    self?.navigationController?.pushViewController(vc, animated: true)
}
```

## Video Pattern

```swift
// Describe the video entry point to open.
let item = ZoomCCItem()
item.sdkType = .video
item.entryId = videoEntryId

let video = ZoomCCInterface.sharedInstance().videoService()
video.videoDelegate = self
// Initialize only while the service is still in its initial state.
if video.status == .initial {
    video.initialize(with: item)
}
// Capture self weakly so this controller is not kept alive if the service holds on to the callback.
video.fetchUI { [weak self] vc in
    guard let vc else { return }
    self?.navigationController?.pushViewController(vc, animated: true)
}
```

## Scheduled Callback Pattern

```swift
// Describe the scheduled callback; this item is configured with an API key.
let item = ZoomCCItem()
item.sdkType = .scheduledCallback
item.apiKey = callbackApiKey

let scheduled = ZoomCCInterface.sharedInstance().scheduledCallbackService()
scheduled.scheduledCallbackDelegate = self
// Initialize only while the service is still in its initial state.
if scheduled.status == .initial {
    scheduled.initialize(with: item)
}
// Capture self weakly so this controller is not kept alive if the service holds on to the callback.
scheduled.fetchUI { [weak self] vc in
    guard let vc else { return }
    self?.navigationController?.pushViewController(vc, animated: true)
}
```

## Rejoin Pattern

```swift
/// Forwards an incoming URL to the root view controller's rejoin handler.
/// - Parameters:
///   - app: Not used by this implementation.
///   - url: The URL passed to `rootVC.handleRejoinVideoOpenURL(_:)`.
///   - options: Not used by this implementation.
/// - Returns: The result of `rootVC.handleRejoinVideoOpenURL(_:)`.
func application(
    _ app: UIApplication,
    open url: URL,
    options: [UIApplication.OpenURLOptionsKey: Any] = [:]
) -> Bool {
    let rejoinResult = rootVC.handleRejoinVideoOpenURL(url)
    return rejoinResult
}
```

