# iOS Reference Map

Primary references:
- https://marketplacefront.zoom.us/sdk/contact/ios/index.html
- SDK headers packaged in the iOS SDK zip (`ZoomCCInterface.h`)

## Core Types

- `ZoomCCInterface`
- `ZoomCCContext`
- `ZoomCCItem`
- `ZoomCCCampaignInfo`

## Service Protocols

- `ZoomCCService`
- `ZoomCCChatService`
- `ZoomCCVideoService`
- `ZoomCCScheduledCallbackService`

## Delegate Protocols

- `ZoomCCServiceDelegate`
- `ZoomCCChatServiceDelegate`
- `ZoomCCAppLifecyleDelegate`

## Key Methods

- Interface:
  - `sharedInstance`
  - `chatService`
  - `zvaService`
  - `videoService`
  - `scheduledCallbackService`
  - `getCampaigns`
- Service lifecycle:
  - `initializeWithItem`
  - `login`
  - `logout`
  - `fetchUI`
- Video:
  - `handleRejoinVideoOpenURL:item:videoDelegate:complete:`
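
A minimal sketch of how the service lifecycle methods fit together for chat: `initializeWithItem`, `login`, `fetchUI`, then `logout` when the session ends. `StubItem`, `StubViewController`, `StubService`, `RecordingService`, `startSession`, and `endSession` are stand-ins; check `ZoomCCInterface.h` for the real `ZoomCCItem` and `ZoomCCService` declarations.

```swift
// Stand-in for ZoomCCItem; the `id` field is illustrative only.
struct StubItem {
    let id: String
}

// Stand-in for the `vc` value that fetchUI passes to its closure.
struct StubViewController {}

// Stand-in for ZoomCCService.
protocol StubService: AnyObject {
    func initialize(with item: StubItem)
    func login()
    func fetchUI(_ completion: (StubViewController) -> Void)
    func logout()
}

// Test double that records the name of each lifecycle call in order.
final class RecordingService: StubService {
    private(set) var calls: [String] = []

    func initialize(with item: StubItem) { calls.append("initializeWithItem") }
    func login() { calls.append("login") }
    func fetchUI(_ completion: (StubViewController) -> Void) {
        calls.append("fetchUI")
        completion(StubViewController())
    }
    func logout() { calls.append("logout") }
}

// Chat start order: bind the item, log in, then request the UI.
func startSession(on service: StubService, item: StubItem) {
    service.initialize(with: item)
    service.login()
    service.fetchUI { _ in }
}

// Teardown is a separate step, run when the session is finished.
func endSession(on service: StubService) {
    service.logout()
}

let service = RecordingService()
startSession(on: service, item: StubItem(id: "demo-item"))
endSession(on: service)
print(service.calls.joined(separator: " -> "))
// prints "initializeWithItem -> login -> fetchUI -> logout"
```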

## Deprecation Note

- `onService:error:detail:` is deprecated.
- Use `onService:error:detail:description:` instead.

