# iOS Common Issues

## Service Starts But View Never Appears

Cause:
- The `fetchUI` result is not handled, or the view controller is shown through the wrong navigation path (push vs. present).

Fix:
- Ensure the returned view controller is pushed or presented on the main thread.
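
A minimal sketch of this fix, where `fetchUI` delivers its result through a completion closure that receives an optional view controller. `ServiceUIProvider`, `runOnMain`, `showServiceUI`, and `display` are hypothetical names, not SDK API; check the real `fetchUI` signature in the SDK headers.

```swift
import Foundation

/// Hypothetical helper: runs `work` now if on the main thread, otherwise dispatches it there.
func runOnMain(_ work: @escaping () -> Void) {
    if Thread.isMainThread {
        work()
    } else {
        DispatchQueue.main.async { work() }
    }
}

/// Hypothetical stand-in for the SDK service.
protocol ServiceUIProvider {
    associatedtype Screen
    func fetchUI(_ completion: @escaping (Screen?) -> Void)
}

/// Fetches the screen and hands it to `show` on the main thread.
/// A nil result goes to `onMissing` so the failure is visible instead of silent.
func showServiceUI<P: ServiceUIProvider>(
    from provider: P,
    show: @escaping (P.Screen) -> Void,
    onMissing: @escaping () -> Void
) {
    provider.fetchUI { screen in
        runOnMain {
            guard let screen = screen else {
                onMissing()
                return
            }
            show(screen)
        }
    }
}

#if canImport(UIKit)
import UIKit

/// Hypothetical `show` implementation: push when the host has a navigation stack,
/// otherwise present modally. A UINavigationController cannot be pushed, so it is presented.
@MainActor
func display(_ viewController: UIViewController, from host: UIViewController) {
    if let navigation = host.navigationController,
       !(viewController is UINavigationController) {
        navigation.pushViewController(viewController, animated: true)
    } else {
        host.present(viewController, animated: true)
    }
}
#endif
```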

## App Background/Foreground Breaks Session

Cause:
- App lifecycle callbacks are not forwarded to the SDK.

Fix:
- Forward each app delegate lifecycle callback to `ZoomCCInterface`.
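
One way the wiring might look. `SDKLifecycleSink`, its method names, and `forward` are hypothetical; the assumption is that you write a small adapter conforming to the protocol that calls the matching `ZoomCCInterface` methods listed in the SDK headers.

```swift
import Foundation

/// Hypothetical adapter protocol; these method names are NOT the `ZoomCCInterface` API.
protocol SDKLifecycleSink: AnyObject {
    func didBecomeActive()
    func willResignActive()
    func didEnterBackground()
    func willTerminate()
}

enum AppLifecycleEvent {
    case didBecomeActive, willResignActive, didEnterBackground, willTerminate
}

/// Routes each event to one sink method; the exhaustive switch flags any unhandled case.
func forward(_ event: AppLifecycleEvent, to sink: SDKLifecycleSink?) {
    switch event {
    case .didBecomeActive: sink?.didBecomeActive()
    case .willResignActive: sink?.willResignActive()
    case .didEnterBackground: sink?.didEnterBackground()
    case .willTerminate: sink?.willTerminate()
    }
}

#if canImport(UIKit)
import UIKit

final class AppDelegate: UIResponder, UIApplicationDelegate {
    /// Assumed to be assigned once the SDK is set up.
    var sdkLifecycle: SDKLifecycleSink?

    func applicationDidBecomeActive(_ application: UIApplication) {
        forward(.didBecomeActive, to: sdkLifecycle)
    }

    func applicationWillResignActive(_ application: UIApplication) {
        forward(.willResignActive, to: sdkLifecycle)
    }

    func applicationDidEnterBackground(_ application: UIApplication) {
        forward(.didEnterBackground, to: sdkLifecycle)
    }

    func applicationWillTerminate(_ application: UIApplication) {
        forward(.willTerminate, to: sdkLifecycle)
    }
}
#endif
```

In scene-based apps, UIKit delivers the active and background transitions to the scene delegate rather than the app delegate, so those events would be forwarded from there.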

## Rejoin URL Arrives But Rejoin Fails

Cause:
- The URL scheme does not match, or the context is not initialized when the URL is handled.

Fix:
- Verify the URL types configuration, rejoin URL settings, and context setup before calling the rejoin API.
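
These checks can be sketched as a scheme lookup plus a small gate, assuming the rejoin URL uses a custom scheme declared under `CFBundleURLTypes` in `Info.plist`. `isSchemeRegistered`, `RejoinGate`, and the `rejoin` closure (which would wrap the real rejoin API) are hypothetical.

```swift
import Foundation

/// Hypothetical check: is `scheme` declared in the given Info.plist dictionary?
/// In an app, pass `Bundle.main.infoDictionary ?? [:]`.
func isSchemeRegistered(_ scheme: String, in info: [String: Any]) -> Bool {
    let types = (info["CFBundleURLTypes"] as? [[String: Any]]) ?? []
    let schemes: [String] = types.flatMap { ($0["CFBundleURLSchemes"] as? [String]) ?? [] }
    return schemes.contains { $0.lowercased() == scheme.lowercased() }
}

/// Hypothetical gate that delays the rejoin call until the context is ready.
final class RejoinGate {
    private let expectedScheme: String
    private let rejoin: (URL) -> Void  // Assumed wrapper around the SDK rejoin API.
    private var contextReady = false
    private var pendingURL: URL?

    init(expectedScheme: String, rejoin: @escaping (URL) -> Void) {
        self.expectedScheme = expectedScheme.lowercased()
        self.rejoin = rejoin
    }

    /// Returns false on a scheme mismatch; otherwise rejoins now or stores the URL.
    func handle(_ url: URL) -> Bool {
        guard url.scheme?.lowercased() == expectedScheme else { return false }
        if contextReady {
            rejoin(url)
        } else {
            pendingURL = url  // Only the most recent URL is kept.
        }
        return true
    }

    /// Call after context setup; replays the stored URL once, if there is one.
    func markContextReady() {
        contextReady = true
        if let url = pendingURL {
            pendingURL = nil
            rejoin(url)
        }
    }
}
```

Storing the URL covers a cold launch, where the link can arrive before context setup finishes.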

## Duplicate or Stale Channel Sessions

Cause:
- The previous service instance stays active when the channel is switched.

Fix:
- End the current engagement and rebuild the service item when the channel or campaign context changes.
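
A minimal sketch of the end-then-rebuild order, assuming ending an engagement completes synchronously. `ChannelContext`, `ChannelService`, `endEngagement`, and `ChannelSwitcher` are hypothetical stand-ins for the SDK item and service types.

```swift
/// Hypothetical description of what the service item is built from.
struct ChannelContext: Equatable {
    let channel: String
    let campaignID: String?
}

/// Hypothetical stand-in; `endEngagement` is NOT a confirmed SDK method name.
protocol ChannelService: AnyObject {
    func endEngagement()
}

/// Keeps at most one service instance active at a time.
final class ChannelSwitcher {
    private let makeService: (ChannelContext) -> ChannelService
    private var current: (context: ChannelContext, service: ChannelService)?

    /// `makeService` is assumed to build a fresh service item and service for the context.
    init(makeService: @escaping (ChannelContext) -> ChannelService) {
        self.makeService = makeService
    }

    /// Reuses the service for an unchanged context; otherwise ends it and builds a new one.
    func activate(_ next: ChannelContext) -> ChannelService {
        if let current = current, current.context == next {
            return current.service
        }
        current?.service.endEngagement()
        let service = makeService(next)
        current = (context: next, service: service)
        return service
    }
}
```

If the SDK reports the end of an engagement asynchronously, the rebuild should wait for that callback.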

## Error Callback Signature Drift

Cause:
- Only the deprecated callback signature is implemented.

Fix:
- Implement `onService:error:detail:description:` and keep compatibility wrappers for the deprecated signature as needed.
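
A sketch of the wrapper pattern, with both callbacks routed into one handler. The selector names are the current `onService:error:detail:description:` and the deprecated `onService:error:detail:`; `ServiceError` and `ErrorHandler` are this example's own helpers and `Any` is a placeholder for each parameter type, so copy the real signatures from the SDK headers.

```swift
/// Hypothetical normalized error passed to app code.
struct ServiceError {
    let code: Any
    let detail: Any
    let description: Any?
}

/// Hypothetical delegate object; a real one would adopt the SDK's delegate protocol.
final class ErrorHandler {
    private let report: (ServiceError) -> Void

    init(report: @escaping (ServiceError) -> Void) {
        self.report = report
    }

    /// Swift spelling of `onService:error:detail:description:`.
    func onService(_ service: Any, error: Any, detail: Any, description: Any?) {
        report(ServiceError(code: error, detail: detail, description: description))
    }

    /// Deprecated `onService:error:detail:`: forwards to the current one without a description.
    func onService(_ service: Any, error: Any, detail: Any) {
        onService(service, error: error, detail: detail, description: nil)
    }
}
```

If an SDK version invokes both callbacks for the same error, this wrapper would report it twice; check that before keeping it.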

