# Zoom Contact Center Environment Variables

## Standard `.env` keys

| Variable | Required for | Used for | Where to find |
| --- | --- | --- | --- |
| `ZOOM_CLIENT_ID` | API/OAuth integrations | OAuth app identity for Contact Center APIs | Zoom Marketplace -> OAuth app -> App Credentials |
| `ZOOM_CLIENT_SECRET` | API/OAuth integrations | OAuth token exchange | Zoom Marketplace -> OAuth app -> App Credentials |
| `ZOOM_REDIRECT_URI` | User OAuth flow | OAuth callback URL | Zoom Marketplace -> OAuth redirect/allow list |
| `ZCC_CHAT_ENTRY_ID` | Web/chat entry flows | Contact Center chat entry point routing | Contact Center Admin -> Flows -> Entry Points |
| `ZCC_VIDEO_ENTRY_ID` | Video engagement flows | Contact Center video entry point routing | Contact Center Admin -> Flows -> Entry Points |
| `ZCC_ZVA_ENTRY_ID` | Virtual Agent flows (optional) | Virtual Agent entry point routing | Contact Center Admin -> Flows -> Entry Points |
| `ZCC_CAMPAIGN_API_KEY` | Campaign/web embed mode | Campaign authorization for web embed | Contact Center Admin -> Campaign Management -> Web and In-App -> Embed Web Tag |
| `ZCC_WEB_API_KEY` | Web SDK/embed mode | Client-side Contact Center embed initialization | Contact Center Admin -> Campaign Management -> Web and In-App -> Embed Web Tag |
| `ZCC_SCHEDULED_CALLBACK_API_KEY` | Scheduled callback flows | Callback scheduling authorization | Contact Center campaign/flow callback configuration |
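
Because the required keys depend on which flows an app uses, a startup check can catch gaps early. This is a minimal sketch, assuming the `.env` values are already loaded into the process environment. The mode names, `REQUIRED_KEYS`, and `missing_keys` are hypothetical and are not part of any Zoom SDK.

```python
import os
from collections.abc import Iterable, Mapping
from typing import Optional

# Hypothetical mode names mapped to the variables in the table.
REQUIRED_KEYS = {
    "api": ("ZOOM_CLIENT_ID", "ZOOM_CLIENT_SECRET"),
    "user_oauth": ("ZOOM_CLIENT_ID", "ZOOM_CLIENT_SECRET", "ZOOM_REDIRECT_URI"),
    "chat": ("ZCC_CHAT_ENTRY_ID",),
    "video": ("ZCC_VIDEO_ENTRY_ID",),
    "campaign": ("ZCC_CAMPAIGN_API_KEY",),
    "web_embed": ("ZCC_WEB_API_KEY",),
    "scheduled_callback": ("ZCC_SCHEDULED_CALLBACK_API_KEY",),
}


def missing_keys(
    modes: Iterable[str], env: Optional[Mapping[str, str]] = None
) -> list[str]:
    """Return the sorted names of required keys that are unset or blank."""
    source = os.environ if env is None else env
    needed = {key for mode in modes for key in REQUIRED_KEYS[mode]}
    return sorted(key for key in needed if not source.get(key, "").strip())


# Placeholder values for illustration only.
sample_env = {"ZOOM_CLIENT_ID": "placeholder", "ZOOM_CLIENT_SECRET": "placeholder"}
print(missing_keys(["user_oauth", "chat"], sample_env))
# ['ZCC_CHAT_ENTRY_ID', 'ZOOM_REDIRECT_URI']
```

The helper reports key names only, never values, so its output is safe to log.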

## Runtime-only values

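- `ZOOM_ACCESS_TOKEN` (returned by the OAuth token exchange; it expires, so obtain it at runtime instead of storing it in `.env`)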
- Contact/session IDs issued by Contact Center runtime APIs
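
In the user OAuth flow, the access token comes from exchanging an authorization code using the `ZOOM_*` values. This is a minimal server-side sketch, assuming a standard OAuth 2.0 authorization code grant with HTTP Basic client authentication and `https://zoom.us/oauth/token` as the token endpoint (confirm both against Zoom's OAuth documentation). The helper names are hypothetical.

```python
import base64
import json
import urllib.parse
import urllib.request
from collections.abc import Mapping

# Assumption: token endpoint URL; verify against Zoom's OAuth documentation.
TOKEN_URL = "https://zoom.us/oauth/token"


def build_token_request(code: str, env: Mapping[str, str]) -> urllib.request.Request:
    """Hypothetical helper: build the POST that trades a code for a token."""
    credentials = f"{env['ZOOM_CLIENT_ID']}:{env['ZOOM_CLIENT_SECRET']}"
    basic = base64.b64encode(credentials.encode("utf-8")).decode("ascii")
    body = urllib.parse.urlencode({
        "grant_type": "authorization_code",
        "code": code,
        # Must match the redirect URI used in the authorization request.
        "redirect_uri": env["ZOOM_REDIRECT_URI"],
    }).encode("ascii")
    headers = {
        "Authorization": f"Basic {basic}",
        "Content-Type": "application/x-www-form-urlencoded",
    }
    return urllib.request.Request(TOKEN_URL, data=body, headers=headers, method="POST")


def fetch_access_token(code: str, env: Mapping[str, str]) -> str:
    """Hypothetical helper: send the request and return the access token."""
    request = build_token_request(code, env)
    with urllib.request.urlopen(request, timeout=10) as response:
        return json.load(response)["access_token"]
```

Building the request separately from sending it keeps the credential handling testable without network access. Refresh tokens and error handling are left out.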

## Notes

- Contact Center implementations often need both OAuth credentials (`ZOOM_*`) and flow entry IDs or campaign keys (`ZCC_*`).
- Keep OAuth secrets and campaign keys out of source control, and never ship `ZOOM_CLIENT_SECRET` in client-side code.
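
One way to keep secrets on the server is to pass browser-bound values through an explicit allowlist at runtime. This is a minimal sketch, assuming the browser needs only `ZCC_WEB_API_KEY` and the entry IDs; adjust the list to what your embed mode requires. `CLIENT_ALLOWLIST` and `client_config` are hypothetical names.

```python
from collections.abc import Mapping

# Assumption: only these values are needed by the client-side embed.
CLIENT_ALLOWLIST = (
    "ZCC_WEB_API_KEY",
    "ZCC_CHAT_ENTRY_ID",
    "ZCC_VIDEO_ENTRY_ID",
    "ZCC_ZVA_ENTRY_ID",
)


def client_config(env: Mapping[str, str]) -> dict[str, str]:
    """Return only allowlisted, non-empty values for delivery to the browser."""
    return {key: env[key] for key in CLIENT_ALLOWLIST if env.get(key)}


# Placeholder values for illustration only.
server_env = {
    "ZOOM_CLIENT_SECRET": "server-only",
    "ZCC_WEB_API_KEY": "web-key",
    "ZCC_CHAT_ENTRY_ID": "chat-entry",
}
print(client_config(server_env))
# {'ZCC_WEB_API_KEY': 'web-key', 'ZCC_CHAT_ENTRY_ID': 'chat-entry'}
```

An allowlist fails closed: a newly added secret stays server-side until someone exposes it on purpose.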
