---
title: "Forum-Derived Top Questions (Contact Center)"
---

# Forum-Derived Top Questions (Contact Center)

Use this as a checklist of the most common recent Developer Forum questions about Zoom Contact Center integrations.

## Fast Routing Questions (Ask First)

- Surface: Contact Center app in the Zoom client, web SDK/campaign embed, Smart Embed, or REST API workflow.
- Runtime: web, Android, or iOS, plus the exact SDK version.
- Auth context: app type, scopes, token owner, and Contact Center admin role.
- Resource target: queue/flow/engagement IDs and expected channel (`voice`, `video`, `chat`, callback).
- Failure proof: exact endpoint/event, full response code/message, and one representative payload.
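
These routing questions can be turned into a quick intake check. This is a minimal sketch, assuming a report is collected as a plain dictionary; the field names and `missing_routing_info` are hypothetical and not part of any Zoom API.

```python
# Hypothetical field names, one per routing question, in checklist order.
ROUTING_FIELDS = (
    "surface",
    "runtime",
    "auth_context",
    "resource_target",
    "failure_proof",
)


def missing_routing_info(report: dict) -> list[str]:
    """Return the routing fields that are absent or blank, in checklist order."""
    return [
        field
        for field in ROUTING_FIELDS
        # Treat a missing key, None, and whitespace-only text as unanswered.
        if not str(report.get(field) or "").strip()
    ]
```

Ask for whatever the function returns before proposing a fix.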

## Smart Embed Login/Origin Problems

Common asks:
- The login popup completes, but the embed never receives the session.
- The embed fails in the hosted environment while a local HTML test works.

Answer pattern:
- Verify that the allowed-domain configuration exactly matches the production origin.
- Validate how the page uses `origin` and what it assumes about the `postMessage` contract.
- Check iframe, sandbox, and CSP restrictions in the hosted environment.
- Reproduce with a minimal embed-only page to rule out app-layer interference.
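
The exact-match check is easy to get wrong by eye, because a browser origin is the combination of scheme, host, and port. This is a minimal sketch for `http`/`https` URLs that compares origins exactly; the helper names are hypothetical.

```python
from urllib.parse import urlsplit

DEFAULT_PORTS = {"http": 80, "https": 443}


def origin_of(url: str) -> str:
    """Reduce an http(s) URL to scheme://host[:port], dropping default ports."""
    parts = urlsplit(url)
    host = parts.hostname or ""  # hostname is already lowercased
    if parts.port is None or parts.port == DEFAULT_PORTS.get(parts.scheme):
        return f"{parts.scheme}://{host}"
    return f"{parts.scheme}://{host}:{parts.port}"


def origin_allowed(page_url: str, allow_list: list[str]) -> bool:
    """True when the page's origin equals the origin of one of the given URLs."""
    return origin_of(page_url) in {origin_of(entry) for entry in allow_list}
```

A `www.` prefix, a different scheme, or a non-default port each produce a different origin, so compare against the URL that production actually serves.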

## Token Works for Phone but Contact Center API Returns 401

Common asks:
- The same bearer token can call Phone endpoints, but Contact Center endpoints reject it with an invalid-token error.

Answer pattern:
- Confirm the Contact Center scopes are on the active token, not only in the app configuration.
- Confirm the requester has Contact Center admin permissions in the target account.
- Confirm the account context has not changed (owner/admin reassignment can break calls that previously worked).
- Regenerate the token after any scope or role change.
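
One way to check the active token rather than the app configuration is to compare the scopes granted in the token response with the scopes the endpoint needs. This is a minimal sketch, assuming the response carries a space-delimited `scope` field as described in OAuth 2.0; `missing_scopes` and the scope names are hypothetical placeholders.

```python
def missing_scopes(token_response: dict, required: set[str]) -> set[str]:
    """Return the required scopes that the issued token was not granted."""
    # Assumption: granted scopes arrive as one space-delimited string.
    granted = set(token_response.get("scope", "").split())
    return required - granted


# Placeholder scope names; use the ones listed for the endpoint you call.
token = {"access_token": "redacted", "scope": "example_phone:read"}
gaps = missing_scopes(token, {"example_contact_center:read"})
```

A non-empty result points to adding the scope and regenerating the token; an empty result shifts attention to the admin role and account context.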

## Event Gaps and State-Change Confusion

Common asks:
- `contact_center.user_status_changed` or engagement events appear to be missing.
- A documented event does not fire at the expected point in the lifecycle.

Answer pattern:
- Attach listeners before the channel or session starts.
- Verify that the event is emitted for the specific channel and engagement phase.
- Confirm network and security layers are not blocking webhook deliveries.
- Add reconciliation logic instead of assuming every state transition emits exactly one event.
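
Reconciliation can be sketched as a cache that ignores stale or duplicate events and is periodically corrected from a fresh snapshot. This is a minimal sketch, assuming events carry a comparable timestamp and that current statuses can be fetched separately; `StatusCache` and its methods are hypothetical.

```python
from typing import Optional


class StatusCache:
    """Hypothetical per-user status store fed by events and snapshots."""

    def __init__(self) -> None:
        self._state: dict[str, tuple[int, str]] = {}  # user_id -> (ts, status)

    def status(self, user_id: str) -> Optional[str]:
        entry = self._state.get(user_id)
        return entry[1] if entry else None

    def apply(self, user_id: str, status: str, ts: int) -> bool:
        """Store the status unless an equal or newer timestamp is already held."""
        current = self._state.get(user_id)
        if current is not None and ts <= current[0]:
            return False  # duplicate or out-of-order update
        self._state[user_id] = (ts, status)
        return True

    def reconcile(self, snapshot: dict[str, str], ts: int) -> list[str]:
        """Apply a snapshot taken at ts; return users whose status was corrected."""
        repaired = []
        for user_id, status in snapshot.items():
            previous = self.status(user_id)
            if self.apply(user_id, status, ts) and previous != status:
                repaired.append(user_id)
        return repaired
```

Logging the users returned by `reconcile` gives a rough measure of how often events are being missed.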

## Recordings and Transcripts Edge Cases

Common asks:
- Recording rows exist, but the media or transcript is unavailable.
- The transcript download fails, or the payload differs from what was expected.

Answer pattern:
- Check the recording duration and status before attempting a download.
- Handle not-ready and no-recording states explicitly.
- Retry with bounded backoff for newly completed engagements.
- Keep fallback handling for empty or partial recording metadata.

## Analytics Pagination Repeats First Page

Common asks:
- Paging with `next_page_token` keeps returning the same records from historical analytics endpoints.

Answer pattern:
- Keep all filter and sort parameters identical on every page request.
- Send the token exactly as returned, without modifying it.
- Add duplicate-page detection and stop conditions to the client code.
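
A paging loop with those safeguards might look like this minimal sketch. Only `next_page_token` comes from the forum question; `fetch_page` and the page cap are the example's own.

```python
import json
from typing import Callable


class PaginationLoopError(RuntimeError):
    """Raised when paging repeats a page or exceeds the page cap."""


def fetch_all(
    fetch_page: Callable[[dict], tuple[list[dict], str]],  # hypothetical API wrapper returning (rows, next_page_token)
    filters: dict,
    max_pages: int = 1000,
) -> list[dict]:
    base_params = dict(filters)  # snapshot filters so they cannot change mid-run
    records: list[dict] = []
    seen_pages: set[tuple] = set()
    token = ""

    for _ in range(max_pages):
        params = dict(base_params)
        if token:
            params["next_page_token"] = token  # sent exactly as returned
        rows, token = fetch_page(params)

        # Fingerprint the page by its row contents.
        fingerprint = tuple(json.dumps(row, sort_keys=True) for row in rows)
        if fingerprint and fingerprint in seen_pages:
            raise PaginationLoopError("duplicate page received")
        seen_pages.add(fingerprint)
        records.extend(rows)

        if not token:  # token exhausted
            return records

    raise PaginationLoopError("page cap reached")
```

Raising on a repeated page, rather than returning early, keeps a truncated result from being mistaken for a complete one.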

## Data Availability Boundaries

Common asks:
- How to access in-progress chat messages or other live interaction data.

Answer pattern:
- Distinguish near-real-time events from post-engagement reporting APIs.
- Set expectations early when the requested in-progress data is not exposed.
- Design workflows around the available lifecycle events and finalized engagement data.
