# Samples Validation Summary

This summary captures lifecycle and architecture checks against these references:

- Web:
  - https://github.com/zoom/ZCC-Zoom-App-Advanced-Sample
  - https://github.com/zoom/zcc-javascript-quickstart
  - https://github.com/zoom/zcc-nextjs-sample
- iOS package: `ios-zccsdk-5.2.0.zip`
- Android package: `android-zccsdk-5.2.0.zip`

## Confirmed Lifecycle Patterns

1. Contact Center App (Zoom Apps SDK):
   - Configure capabilities.
   - Query the engagement context and status.
   - Subscribe to engagement change events.
   - Persist state keyed by `engagementId`.

2. Android Native:
   - Initialize the SDK in `Application.onCreate`.
   - Call the service's `init` with a `ZoomCCItem`.
   - Use `fetchUI` to present the channel.
   - Call `logoff` and `releaseZoomCCService` on cleanup.

3. iOS Native:
   - Set `ZoomCCInterface.sharedInstance().context`.
   - Initialize the service with an item.
   - Use `fetchUI` to present the channel.
   - Forward app lifecycle callbacks to the SDK.
   - Use the rejoin handler path to reconnect video.
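
The Contact Center App pattern (item 1) can be sketched as follows to show the call order and the per-`engagementId` state. This is a minimal sketch: `EngagementClient`, its methods, `EngagementStore`, and the `notes` field are hypothetical stand-ins rather than Zoom Apps SDK names, status handling is left out, and an in-memory `Map` stands in for real persistence.

```typescript
// Assumption: every name below is hypothetical; map it to the real SDK calls.
interface EngagementContext {
  engagementId: string;
}

interface EngagementClient {
  configure(capabilities: string[]): Promise<void>;
  getContext(): Promise<EngagementContext>;
  onContextChange(handler: (ctx: EngagementContext) => void): void;
}

interface EngagementState {
  notes: string; // hypothetical per-engagement app state
}

class EngagementStore {
  // In-memory only; swap in durable storage if state must survive a reload.
  private states = new Map<string, EngagementState>();
  private activeId: string | null = null;

  // Marks an engagement as active, creating its state on first use.
  activate(engagementId: string): EngagementState {
    let state = this.states.get(engagementId);
    if (!state) {
      state = { notes: "" };
      this.states.set(engagementId, state);
    }
    this.activeId = engagementId;
    return state;
  }

  // Returns the state of the active engagement, if there is one.
  current(): EngagementState | undefined {
    return this.activeId === null ? undefined : this.states.get(this.activeId);
  }
}

async function startApp(
  client: EngagementClient,
  store: EngagementStore,
  capabilities: string[],
): Promise<void> {
  await client.configure(capabilities); // configure capabilities first
  const ctx = await client.getContext(); // query the current engagement
  store.activate(ctx.engagementId);
  // Switch the active state whenever the engagement changes.
  client.onContextChange((next) => {
    store.activate(next.engagementId);
  });
}
```

Keying by `engagementId` means that returning to an earlier engagement restores its state instead of overwriting it.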

## Contradictions and Drift Signals

- Some docs show a simplified `service.init("EntryId")` signature, while current references emphasize item-based initialization.
- The deprecated iOS error callback still appears in older samples and docs.
- Some public sample manifests contain values that conflict with the expected Contact Center embedding configuration; review them for each environment.
- Scraped reference pages include parser artifacts (`TODO` stubs and error pages) and should not be treated as canonical API surfaces.
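
Two of these signals (string-based `init` calls and parser artifacts) are textual, so a rough pattern scan can flag them for manual review. This is a minimal sketch: `findDriftSignals`, the labels, and the regular expressions are hypothetical.

```typescript
// Assumption: labels and patterns are illustrative heuristics, not an official check.
const DRIFT_PATTERNS: Array<{ label: string; pattern: RegExp }> = [
  // init called with a string literal instead of an item object
  { label: "string-init", pattern: /\.init\(\s*["']/ },
  // TODO stubs left by the scraper
  { label: "parser-artifact", pattern: /\bTODO\b/ },
];

// Returns the label of every pattern that matches the given text.
function findDriftSignals(text: string): string[] {
  return DRIFT_PATTERNS.filter(({ pattern }) => pattern.test(text)).map(
    ({ label }) => label,
  );
}

console.log(findDriftSignals('service.init("EntryId")')); // matches only "string-init"
```

A match is only a prompt to check the page against current references; an empty result does not prove the page is current.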

## Operational Guidance

- Treat samples as architecture guidance, not as an immutable source of truth.
- Resolve conflicts in this order, highest priority first:
  1. Current official docs.
  2. Current platform API reference.
  3. Latest shipped SDK headers/binaries.
  4. Samples.
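
The precedence order above amounts to taking the claim from the highest-ranked source that addresses the question. This is a minimal sketch of that rule; `SourceKind`, `Claim`, `resolveConflict`, and the example inputs are hypothetical.

```typescript
// Assumption: names are illustrative; only the ordering comes from the list above.
type SourceKind = "officialDocs" | "apiReference" | "sdkBinaries" | "samples";

const PRECEDENCE: SourceKind[] = [
  "officialDocs",
  "apiReference",
  "sdkBinaries",
  "samples",
];

interface Claim {
  source: SourceKind;
  statement: string;
}

// Returns the first claim from the highest-priority source present, if any.
function resolveConflict(claims: Claim[]): Claim | undefined {
  for (const kind of PRECEDENCE) {
    const match = claims.find((claim) => claim.source === kind);
    if (match) return match;
  }
  return undefined;
}

// Hypothetical conflict: the API reference outranks the sample.
const winner = resolveConflict([
  { source: "samples", statement: "init takes a string" },
  { source: "apiReference", statement: "init takes an item" },
]);
```

Under this rule a sample is used only when no higher-ranked source covers the question.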

