# Versioning and Compatibility Notes

## Minimum Version Enforcement

- Zoom enforces SDK minimum versions quarterly.
- Enforcement windows are announced in advance.
- SDK versions below the enforced minimum can stop working in production even if your code has not changed.
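
One way to catch an upcoming cutoff early is to compare the running SDK version against both the currently enforced minimum and the next announced one. This is a minimal sketch, assuming plain dotted numeric versions (no pre-release suffixes) and minimums that you copy from Zoom's announcements into your own config. The function names and status labels are hypothetical.

```typescript
// Hypothetical status labels, not part of any Zoom SDK.
type VersionStatus = "ok" | "upgrade-soon" | "blocked";

// Compares dotted numeric versions (assumption: no pre-release suffixes).
// Returns a negative number if a < b, zero if equal, positive if a > b.
function compareVersions(a: string, b: string): number {
  const pa = a.split(".").map(Number);
  const pb = b.split(".").map(Number);
  for (let i = 0; i < Math.max(pa.length, pb.length); i++) {
    // Missing segments count as 0, so "2.1" equals "2.1.0".
    const diff = (pa[i] ?? 0) - (pb[i] ?? 0);
    if (diff !== 0) return diff;
  }
  return 0;
}

// enforcedMin and announcedMin are assumed to come from your own config.
function versionStatus(
  current: string,
  enforcedMin: string,
  announcedMin: string
): VersionStatus {
  if (compareVersions(current, enforcedMin) < 0) return "blocked";
  if (compareVersions(current, announcedMin) < 0) return "upgrade-soon";
  return "ok";
}
```

Comparing segments numerically matters: a plain string comparison would sort `1.10.0` before `1.9.0`.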

## Practical Policy

1. Track the SDK version in runtime telemetry.
2. Upgrade on a scheduled cadence that stays ahead of the quarterly enforcement windows.
3. Validate critical flows on every release:
   - launch/init
   - engagement events
   - channel open/close
   - rejoin (mobile)
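
The per-release validation can be turned into a simple release gate. This is a minimal sketch, assuming your test run produces a report listing the flows that passed; the report shape and function names are hypothetical.

```typescript
type Platform = "web" | "mobile";
type Flow = "launch/init" | "engagement events" | "channel open/close" | "rejoin";

// Hypothetical report produced by your own test run.
interface ReleaseReport {
  sdkVersion: string; // recorded so results can be tied to an SDK version
  platform: Platform;
  passed: Flow[];
}

// Rejoin is required on mobile only; the other flows apply everywhere.
function requiredFlows(platform: Platform): Flow[] {
  const common: Flow[] = ["launch/init", "engagement events", "channel open/close"];
  return platform === "mobile" ? [...common, "rejoin"] : common;
}

// Returns the required flows that did not pass; an empty result means the gate is clear.
function missingFlows(report: ReleaseReport): Flow[] {
  return requiredFlows(report.platform).filter(
    (flow) => report.passed.indexOf(flow) === -1
  );
}
```

A CI step can block the release whenever `missingFlows` returns a non-empty list.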

## Known Drift Patterns

- API shapes that differ between the docs and the generated references.
- Legacy snippets that still show old method signatures.
- Event names and naming styles that differ between product surfaces.
- Deprecated callbacks kept for backward compatibility but superseded by newer signatures.
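
Event naming drift can be contained by mapping every incoming name to one canonical form before dispatching. This is a minimal sketch; the alias table holds placeholder names to replace with your own.

```typescript
// Placeholder aliases for names that differ by more than casing or separators.
const EVENT_ALIASES: Record<string, string> = {
  old_event_name: "new_event_name",
};

// Converts camelCase, kebab-case, dotted, and "on"-prefixed names to snake_case,
// then applies any explicit alias.
function canonicalEventName(raw: string): string {
  const key = raw
    .replace(/^on(?=[A-Z])/, "") // drop a callback-style "on" prefix
    .replace(/([a-z0-9])([A-Z])/g, "$1_$2") // split camelCase boundaries
    .replace(/[\s.:-]+/g, "_") // unify separators
    .toLowerCase();
  return Object.prototype.hasOwnProperty.call(EVENT_ALIASES, key)
    ? EVENT_ALIASES[key]
    : key;
}
```

The regex rules handle only style differences; genuine renames belong in the alias table, where they are easy to review on each upgrade.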

## iOS Notable Deprecation

- `onService:error:detail:` is deprecated.
- Prefer `onService:error:detail:description:`, which adds a `description` argument.

## Smart Embed Version Note

- The docs present Smart Embed v3 as the path forward.
- Keep integration code version-gated if your account still exhibits older embed behavior.
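
A version gate can be a single dispatch point that keeps v3 and legacy code apart. This is a minimal sketch, assuming the embed version for your account is stored in your own config as a string such as `v3`; the handler interface and function names are hypothetical.

```typescript
// Hypothetical pair of entry points for your own integration code.
interface EmbedHandlers<T> {
  v3: () => T;
  legacy: () => T;
}

// Extracts the major version from strings like "v3" or "3.1".
function parseMajor(version: string): number | undefined {
  const match = /^v?(\d+)/i.exec(version.trim());
  return match ? Number(match[1]) : undefined;
}

// configuredVersion is assumed to come from your own account config.
function startEmbed<T>(configuredVersion: string, handlers: EmbedHandlers<T>): T {
  const major = parseMajor(configuredVersion);
  if (major === undefined) {
    // Fail loudly instead of guessing which behavior the account has.
    throw new Error(`Unrecognized embed version: ${configuredVersion}`);
  }
  return major >= 3 ? handlers.v3() : handlers.legacy();
}
```

With one gate, the legacy path can be deleted in a single change once the account no longer needs it.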

## Defensive Design

- Feature-detect methods and events before calling or subscribing to them.
- Keep adapters between your domain model and SDK payloads.
- Do not assume optional fields are present.
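
These rules can be sketched as a feature-detecting call helper plus a payload adapter. This is a minimal sketch; the `Engagement` model is your app's own, and the payload keys (`YOUR_ID_FIELD`, `YOUR_CHANNEL_FIELD`) are placeholders that should be replaced with the fields your SDK version actually sends.

```typescript
interface CallResult {
  supported: boolean;
  value?: unknown;
}

// Calls sdk[method] only if it exists as a function on this SDK version.
function callIfSupported(sdk: object, method: string, ...args: unknown[]): CallResult {
  const fn = (sdk as Record<string, unknown>)[method];
  if (typeof fn !== "function") return { supported: false };
  return { supported: true, value: fn.apply(sdk, args) }; // keep `this` bound to sdk
}

// Domain model owned by your app, not by the SDK.
interface Engagement {
  id: string;
  channel: string | null;
}

// Adapter: validates an untyped payload and maps it to the domain model.
function toEngagement(payload: unknown): Engagement | null {
  if (typeof payload !== "object" || payload === null) return null;
  const p = payload as Record<string, unknown>;
  const id = p.YOUR_ID_FIELD; // placeholder field name
  if (typeof id !== "string") return null;
  // Optional field: represent absence explicitly instead of assuming a value.
  return { id, channel: typeof p.YOUR_CHANNEL_FIELD === "string" ? p.YOUR_CHANNEL_FIELD : null };
}
```

When a payload shape changes, only the adapter needs an update; the rest of the app keeps using the domain type.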

