# High-Level Scenarios

## 1. Agent Notes App in Contact Center

Goal:
- The agent writes notes that stay tied to the right engagement as the context switches.

Flow:
1. Call `config` on the Zoom Apps SDK with the engagement capabilities.
2. Call `getEngagementContext` and `getEngagementStatus` to load the initial state.
3. Store notes keyed by `engagementId`.
4. On `onEngagementContextChange`, swap the UI state to the selected engagement.
5. When `onEngagementStatusChange` reports `end`, finalize or clear that engagement's draft.
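
A minimal sketch of this flow, showing how drafts keyed by `engagementId` survive a context switch. The API and event names come from the steps above, and the calls and payload shapes follow the Contact Center web example; `EngagementSdk`, `EngagementNotes`, and `startNotesApp` are this sketch's own names, with `EngagementSdk` typing only the `zoomSdk` calls used here.

```typescript
// Payload shapes: `engagementContext.engagementId` and `engagementStatus.state`.
interface EngagementContextPayload {
  engagementContext?: { engagementId?: string };
}

interface EngagementStatusPayload {
  engagementStatus?: { state?: string };
}

// Local typing for the `zoomSdk` calls used below, not the SDK's own types.
interface EngagementSdk {
  config(options: { version: string; capabilities: string[] }): Promise<unknown>;
  callZoomApi(name: "getEngagementContext"): Promise<EngagementContextPayload>;
  callZoomApi(name: "getEngagementStatus"): Promise<EngagementStatusPayload>;
  addEventListener(name: "onEngagementContextChange", listener: (evt: EngagementContextPayload) => void): void;
  addEventListener(name: "onEngagementStatusChange", listener: (evt: EngagementStatusPayload) => void): void;
}

// Hypothetical store holding one draft per engagement.
class EngagementNotes {
  private readonly drafts = new Map<string, string>();
  private activeId: string | null = null;

  // Draft for the selected engagement, or an empty string if there is none.
  current(): string {
    return this.activeId === null ? "" : this.drafts.get(this.activeId) ?? "";
  }

  switchTo(engagementId: string | null): string {
    this.activeId = engagementId;
    return this.current();
  }

  write(text: string): void {
    if (this.activeId === null) throw new Error("No active engagement");
    this.drafts.set(this.activeId, text);
  }

  // On "end", remove the selected engagement's draft and return it so the caller can persist it.
  applyStatus(state: string | undefined): { engagementId: string; text: string } | undefined {
    if (state !== "end" || this.activeId === null) return undefined;
    const engagementId = this.activeId;
    const draft = this.drafts.get(engagementId);
    this.drafts.delete(engagementId);
    this.activeId = null;
    return draft === undefined ? undefined : { engagementId, text: draft };
  }
}

async function startNotesApp(
  sdk: EngagementSdk,
  notes: EngagementNotes,
  render: (text: string) => void,
  save: (engagementId: string, text: string) => void,
): Promise<void> {
  await sdk.config({
    version: "0.16.0",
    capabilities: [
      "getEngagementContext",
      "getEngagementStatus",
      "onEngagementContextChange",
      "onEngagementStatusChange",
    ],
  });

  const handleStatus = (update: EngagementStatusPayload): void => {
    const finalNote = notes.applyStatus(update.engagementStatus?.state);
    if (finalNote !== undefined) save(finalNote.engagementId, finalNote.text);
    render(notes.current());
  };
  sdk.addEventListener("onEngagementContextChange", (evt) =>
    render(notes.switchTo(evt.engagementContext?.engagementId || null)),
  );
  sdk.addEventListener("onEngagementStatusChange", handleStatus);

  // Load the initial engagement, then apply its current status.
  const ctx = await sdk.callZoomApi("getEngagementContext");
  render(notes.switchTo(ctx.engagementContext?.engagementId || null));
  handleStatus(await sdk.callZoomApi("getEngagementStatus"));
}
```

The status handler applies `end` to the selected engagement, so drafts stored for other engagements are left in place.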

## 2. Web Chat Campaign Launch

Goal:
- The product team controls targeting in the admin settings without redeploying code.

Flow:
1. Add the campaign web tag script.
2. Wait for the `zoomCampaignSdk:ready` event.
3. Call `open`, `show`, `hide`, or `close` programmatically as needed.
4. Listen for engagement events to drive analytics and CRM writes.
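
One way to honor the ready gate is to queue commands until `zoomCampaignSdk:ready` fires. This sketch assumes the four commands are zero-argument methods on the SDK object and that the event arrives through `addEventListener`; `createCampaignController` and `getSdk` are hypothetical names.

```typescript
type CampaignCommand = "open" | "show" | "hide" | "close";

// Assumption: each command is a zero-argument method on the SDK object.
type CampaignSdk = Record<CampaignCommand, () => void>;

// Assumption: the ready event is delivered by something like `window`.
interface ReadySource {
  addEventListener(type: string, listener: () => void): void;
}

// Hypothetical helper: returns a function that is safe to call before the SDK is ready.
function createCampaignController(
  source: ReadySource,
  getSdk: () => CampaignSdk,
): (command: CampaignCommand) => void {
  let ready = false;
  const pending: CampaignCommand[] = [];

  source.addEventListener("zoomCampaignSdk:ready", () => {
    ready = true;
    // Drain the queue in the order the commands were requested.
    for (const command of pending.splice(0)) getSdk()[command]();
  });

  return (command) => {
    if (ready) getSdk()[command]();
    else pending.push(command);
  };
}
```

Create the controller before the web tag script loads; if the listener is registered after the event has fired, queued commands never run.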

## 3. Mobile Chat and Video with Native SDK

Goal:
- The customer's mobile app can launch chat or video and recover from interruptions.

Flow:
1. Initialize the SDK context at app startup.
2. Build a `ZoomCCItem` for the channel.
3. Initialize the service, attach delegates/listeners, and launch the UI.
4. Handle disconnects and rejoin links for video.
5. End the flow and release service resources.
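
The ordering in this flow can be sketched as a small state machine. This is a platform-neutral model rather than native SDK code: every phase and action name is hypothetical.

```typescript
// Hypothetical phase and action names; none are SDK identifiers.
type SessionPhase = "idle" | "sdkReady" | "serviceReady" | "active" | "disconnected" | "released";
type SessionAction = "initSdk" | "initService" | "launchUi" | "disconnect" | "rejoin" | "end";

const transitions: Record<SessionPhase, Partial<Record<SessionAction, SessionPhase>>> = {
  idle: { initSdk: "sdkReady" },
  // initService covers building the item and attaching delegates/listeners.
  sdkReady: { initService: "serviceReady" },
  serviceReady: { launchUi: "active", end: "released" },
  active: { disconnect: "disconnected", end: "released" },
  disconnected: { rejoin: "active", end: "released" },
  released: {},
};

// Returns the next phase, or throws if the action is out of order.
function nextPhase(phase: SessionPhase, action: SessionAction): SessionPhase {
  const next = transitions[phase][action];
  if (next === undefined) throw new Error(`Cannot ${action} while ${phase}`);
  return next;
}
```

Every phase that holds a service has an `end` transition, so resources can be released even when the user abandons a disconnected call.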

## 4. Campaign-Mode Channel Router

Goal:
- Select chat, video, Zoom Virtual Agent (ZVA), or scheduled callback at runtime for each campaign.

Flow:
1. Fetch campaigns using the API key.
2. Inspect each campaign's channels.
3. Build a channel-specific item with campaign mode enabled.
4. Release any conflicting service from the previous channel before opening the new one.
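
A minimal sketch of the routing and release order, starting from a campaign that has already been fetched. All types, field names, and the preference-list selection are hypothetical, and it releases the previously opened service before opening the next one.

```typescript
// Hypothetical types; the real SDK defines its own campaign, item, and service shapes.
type ChannelKind = "chat" | "video" | "zva" | "scheduledCallback";

interface CampaignInfo {
  id: string;
  channels: ChannelKind[];
}

interface ChannelItem {
  campaignId: string;
  channel: ChannelKind;
  campaignMode: true;
}

interface ChannelService {
  open(item: ChannelItem): void;
  release(): void;
}

class ChannelRouter {
  private readonly services: Record<ChannelKind, ChannelService>;
  private active: ChannelService | null = null;

  constructor(services: Record<ChannelKind, ChannelService>) {
    this.services = services;
  }

  route(campaign: CampaignInfo, preferred: ChannelKind[]): ChannelItem {
    // Pick the first preferred channel that the campaign offers.
    const channel = preferred.find((kind) => campaign.channels.includes(kind));
    if (channel === undefined) throw new Error(`No usable channel in campaign ${campaign.id}`);

    // Release the previous service before opening the new channel.
    this.active?.release();
    this.active = null;

    const item: ChannelItem = { campaignId: campaign.id, channel, campaignMode: true };
    const service = this.services[channel];
    service.open(item);
    this.active = service;
    return item;
  }
}
```

The channel is chosen before anything is released, so a campaign with no usable channel leaves the current session running.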

## 5. Smart Embed CRM Integration

Goal:
- Embed the Contact Center softphone in a CRM with screen-pop and contact lookup.

Flow:
1. Load the Smart Embed iframe.
2. Handle `postMessage` events (`zcc-init-config-request`, search, resize, and engagement events).
3. Return contact search results and route the screen-pop in the CRM.
4. Keep feature flags aligned with the Smart Embed version path.
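
The message handling can be sketched as an origin-checked dispatcher. It assumes messages look like `{ type, data }`; that shape and the `createEmbedListener` helper are hypothetical, and event names other than `zcc-init-config-request` are left for you to register from the Smart Embed version you load.

```typescript
// Assumed message envelope; confirm it against the Smart Embed version in use.
interface EmbedMessage {
  type: string;
  data?: unknown;
}

// The subset of a browser message event that the dispatcher reads.
interface IncomingEvent {
  origin: string;
  data: unknown;
}

// A handler may return a reply, such as config or contact search results.
type EmbedHandler = (data: unknown) => EmbedMessage | undefined;

// Hypothetical helper: the returned listener reports whether it handled the event.
function createEmbedListener(
  trustedOrigin: string,
  handlers: Map<string, EmbedHandler>,
  reply: (message: EmbedMessage, targetOrigin: string) => void,
): (incoming: IncomingEvent) => boolean {
  return (incoming) => {
    // Ignore messages that do not come from the iframe's origin.
    if (incoming.origin !== trustedOrigin) return false;

    const message = incoming.data as Partial<EmbedMessage> | null | undefined;
    if (!message || typeof message.type !== "string") return false;

    const handler = handlers.get(message.type);
    if (handler === undefined) return false;

    const response = handler(message.data);
    // Reply only to the trusted origin, never to "*".
    if (response !== undefined) reply(response, trustedOrigin);
    return true;
  };
}
```

In the browser, pass the listener to `window.addEventListener("message", ...)` and implement `reply` with the iframe's `contentWindow.postMessage`. The origin check matters because replies can carry CRM contact data.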

