# Common Drift and Breaks

## Symptom: Engagement Context Missing

Likely causes:
- The app is not running in the Contact Center context.
- Required SDK capabilities are missing from `config`.
- The identity/context token flow is incomplete.

Checks:
1. Confirm the running context is Contact Center.
2. Confirm the declared capabilities include the engagement APIs and events.
3. Confirm the app manifest and feature toggles enable Contact Center.
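
The first two checks can be automated with a small diagnostic. This is a minimal sketch: `AppState` and `diagnoseEngagement` are hypothetical names, and the expected context value is passed in by the caller.

```typescript
// Hypothetical shape: only the values this diagnostic needs.
interface AppState {
  runningContext: string; // context reported at runtime
  capabilities: string[]; // capabilities passed to `config`
}

// List the engagement APIs/events your app actually uses.
const REQUIRED_CAPABILITIES = [
  "getEngagementContext",
  "onEngagementContextChange",
];

// Returns one message per problem; an empty array means both checks passed.
function diagnoseEngagement(state: AppState, expectedContext: string): string[] {
  const problems: string[] = [];
  if (state.runningContext !== expectedContext) {
    problems.push(`unexpected running context: ${state.runningContext}`);
  }
  for (const capability of REQUIRED_CAPABILITIES) {
    if (state.capabilities.indexOf(capability) === -1) {
      problems.push(`missing capability: ${capability}`);
    }
  }
  return problems;
}
```

Collecting every problem instead of stopping at the first one shows a wrong context and a missing capability in the same run.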

## Symptom: Campaign SDK Methods Throw

Likely causes:
- Methods are called before `zoomCampaignSdk:ready` fires.
- The API key is invalid or the campaign configuration is missing.
- The script is blocked by CSP, an ad blocker, or the tag-manager load path.

Checks:
1. Gate method calls on the `zoomCampaignSdk:ready` event.
2. Validate the API key, environment, and script URL.
3. Validate the CSP and domain allow lists.
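
One way to build the ready gate is to queue calls until `zoomCampaignSdk:ready` fires. This is a minimal sketch: `ReadySource` and `createReadyGate` are hypothetical names, and it assumes the event is delivered through `addEventListener` on an object such as `window`.

```typescript
// Hypothetical interface: anything that can deliver the ready event.
// Assumption: in a browser this is `window`.
interface ReadySource {
  addEventListener(type: string, listener: () => void): void;
}

// Returns a function that defers calls until the SDK reports ready.
function createReadyGate(source: ReadySource): (call: () => void) => void {
  let ready = false;
  const pending: Array<() => void> = [];

  source.addEventListener("zoomCampaignSdk:ready", () => {
    ready = true;
    // Empty the queue and run the deferred calls in their original order.
    pending.splice(0).forEach((call) => call());
  });

  return (call) => {
    if (ready) {
      call();
    } else {
      pending.push(call);
    }
  };
}
```

Create the gate before the SDK script loads. A listener registered after the event has fired never runs, so queued calls would wait forever.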

## Symptom: Native Service Not Responding

Likely causes:
- SDK initialization runs too late.
- The channel item is wrong (`entryId` supplied where `apiKey` is expected, or the reverse).
- Listeners/delegates are attached after the service starts.
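
An `entryId` vs `apiKey` mismatch can be caught before the service starts. This platform-neutral sketch uses hypothetical names (`ChannelItem`, `EXPECTED_KEY`, `findPairingError`), and the channel names and channel-to-key mapping are assumptions to confirm for your native SDK version.

```typescript
type ItemKey = "entryId" | "apiKey";

// Hypothetical shape of a channel item.
interface ChannelItem {
  channel: string;
  entryId?: string;
  apiKey?: string;
}

// Assumption: confirm the channel names and keys in the SDK reference.
const EXPECTED_KEY: { [channel: string]: ItemKey | undefined } = {
  chat: "entryId",
  video: "entryId",
  scheduledCallback: "apiKey",
};

// Returns a description of the problem, or null if the expected key is set.
function findPairingError(item: ChannelItem): string | null {
  const expected = EXPECTED_KEY[item.channel];
  if (expected === undefined) {
    return `unknown channel: ${item.channel}`;
  }
  if (!item[expected]) {
    return `${item.channel} expects ${expected}`;
  }
  return null;
}
```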

Checks:
1. Move initialization earlier in the app lifecycle.
2. Validate that the item matches the channel.
3. Register listeners before calling `fetchUI`.
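
The ordering checks can be enforced by routing every start through one helper. This is a platform-neutral sketch: only `fetchUI` comes from this guide, while `ChannelService`, `addListener`, `ServiceListener`, and `startChannel` are hypothetical stand-ins for the native service and its listener/delegate API.

```typescript
// Hypothetical listener/delegate shape.
interface ServiceListener {
  onError(message: string): void;
}

// Hypothetical wrapper around the native channel service.
interface ChannelService {
  addListener(listener: ServiceListener): void;
  fetchUI(): void;
}

// Fails loudly if init has not run, then attaches the listener before starting.
function startChannel(
  sdkInitialized: boolean, // assumption: the app tracks this flag itself
  service: ChannelService,
  listener: ServiceListener
): void {
  if (!sdkInitialized) {
    throw new Error("SDK must be initialized before starting a channel");
  }
  service.addListener(listener);
  service.fetchUI();
}
```

Throwing on late initialization turns an unresponsive service into an explicit error at the call site.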

## Symptom: Rejoin Flow Fails

Likely causes:
- The deep link scheme or host does not match what the app registers.
- The rejoin URL or web relay page is not configured.
- App lifecycle hooks or context are not initialized.

Checks:
1. Verify the platform URL/deep link configuration.
2. Verify the admin rejoin settings.
3. Verify that incoming links reach the rejoin handler.
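
A scheme/host mismatch can be confirmed by comparing the incoming link with the values the app registers. This is a minimal sketch: `RegisteredLink` and `findDeepLinkMismatch` are hypothetical names, and it assumes links of the form `scheme://host/...` with no user info.

```typescript
// Hypothetical shape: the scheme and host registered with the platform.
interface RegisteredLink {
  scheme: string;
  host: string;
}

// Returns which part failed, or null if both scheme and host match.
function findDeepLinkMismatch(
  link: string,
  registered: RegisteredLink
): "format" | "scheme" | "host" | null {
  // Assumption: scheme://host form; the host ends at ":", "/", "?", or "#".
  const match = /^([a-z][a-z0-9+.-]*):\/\/([^/?#:]+)/i.exec(link);
  if (match === null) {
    return "format";
  }
  // Exact comparison, so a difference in letter case is also reported.
  if (match[1] !== registered.scheme) {
    return "scheme";
  }
  if (match[2] !== registered.host) {
    return "host";
  }
  return null;
}
```

For example, with the placeholder registration `{ scheme: "myapp", host: "rejoin" }`, the link `myapp://join?x=1` is reported as a `host` mismatch.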

## Symptom: Behavior Changed After Release

Likely causes:
- A minimum-version enforcement date has passed.
- A deprecated callback was removed or changed.
- The new SDK version changed default channel behavior.
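
To rule out minimum-version enforcement, compare versions numerically, because string comparison sorts `1.10.0` before `1.9.0`. This is a minimal sketch: `isBelowMinimum` is a hypothetical helper, the version numbers are placeholders, and it assumes purely numeric dot-separated versions.

```typescript
// Hypothetical helper. Assumption: versions contain only digits and dots.
function isBelowMinimum(current: string, minimum: string): boolean {
  const currentParts = current.split(".").map(Number);
  const minimumParts = minimum.split(".").map(Number);
  const count = Math.max(currentParts.length, minimumParts.length);

  for (let i = 0; i < count; i++) {
    // Missing segments count as zero, so "2.1" equals "2.1.0".
    const diff = (currentParts[i] || 0) - (minimumParts[i] || 0);
    if (diff !== 0) {
      return diff < 0;
    }
  }
  return false;
}
```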

Checks:
1. Confirm which SDK version is running in production.
2. Review the changelog and deprecation notes.
3. Add adapter guards for optional fields and methods.
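
An adapter guard keeps version differences in one place by checking for a member before using it. This is a minimal sketch: `DriftingApi`, `finish`, `legacyFinish`, `label`, and `createAdapter` are all hypothetical names, not real SDK members.

```typescript
// Hypothetical SDK surface whose members vary between versions.
interface DriftingApi {
  finish?: () => void; // newer method
  legacyFinish?: () => void; // deprecated method
  label?: string; // optional field
}

function createAdapter(api: DriftingApi) {
  return {
    // Prefers the newer method, falls back to the deprecated one,
    // and returns false when neither exists.
    finish(): boolean {
      if (typeof api.finish === "function") {
        api.finish();
        return true;
      }
      if (typeof api.legacyFinish === "function") {
        api.legacyFinish();
        return true;
      }
      return false;
    },
    // Supplies a default when the field is absent.
    label(): string {
      return typeof api.label === "string" ? api.label : "unknown";
    },
  };
}
```

Checking for the member rather than the version number keeps the guard valid when a method is removed in a release you did not anticipate.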

