# Contact Center Web 5-Minute Preflight Runbook

Run through these checks before starting deep debugging.

## Skill Doc Standard Note

- The skill entrypoint is `SKILL.md`.
- This runbook is a recommended operational convention, not a required skill file.
- SDK/API names can drift between versions; validate current names against the official docs or `raw-docs/` before release.

## 1) Confirm Integration Surface

- Confirm the target channel and the integration mode for Web.
- The Contact Center app path and the web embed path follow different lifecycle rules, so confirm which one you are on.
- For mobile SDKs, verify native service lifecycle and listener registration order.

## 2) Confirm Required Credentials

- `entryId` is required for chat, video, and ZVA (Zoom Virtual Agent) entry points.
- `apiKey` is required for scheduled callback and campaign/tag use cases.
- If in-client app behavior is needed, verify Zoom App credentials and required scopes.
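
The `entryId`/`apiKey` mapping above can be checked before any SDK call. This is a minimal sketch: the `UseCase` labels, `ContactCenterConfig`, and `missingCredentials` are hypothetical names, not SDK constants or APIs. It only detects absent or blank values, not invalid ones.

```typescript
// Hypothetical use-case labels for this check; not SDK constants.
type UseCase = "chat" | "video" | "zva" | "scheduledCallback" | "campaign";

// Hypothetical shape of the app's own config.
interface ContactCenterConfig {
  entryId?: string;
  apiKey?: string;
}

// Which credential each use case needs.
const REQUIRED_FIELD: Record<UseCase, keyof ContactCenterConfig> = {
  chat: "entryId",
  video: "entryId",
  zva: "entryId",
  scheduledCallback: "apiKey",
  campaign: "apiKey",
};

// Returns one "useCase: field" entry per credential that is absent or blank.
function missingCredentials(
  useCases: UseCase[],
  config: ContactCenterConfig,
): string[] {
  const missing: string[] = [];
  for (const useCase of useCases) {
    const field = REQUIRED_FIELD[useCase];
    if (!config[field]?.trim()) {
      missing.push(`${useCase}: ${field}`);
    }
  }
  return missing;
}
```

For example, `missingCredentials(["chat", "campaign"], { entryId: "abc" })` returns `["campaign: apiKey"]`.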

## 3) Confirm Lifecycle Order

1. Initialize the SDK context early.
2. Get the channel service and register listeners/delegates before triggering any actions.
3. Authenticate (log in) where required.
4. Start or fetch the channel UI and handle engagement status transitions.
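
The four steps can be sketched as one startup function that enforces their order. `SdkAdapter`, `ChannelService`, and all of their methods are hypothetical wrappers you would map onto the real SDK calls for your version; they are not Zoom API names.

```typescript
// Hypothetical wrapper around a channel service; not a Zoom SDK type.
interface ChannelService {
  onStatusChange(listener: (status: string) => void): void;
  login(): Promise<void>;
  open(): Promise<void>;
}

// Hypothetical wrapper around the SDK entry point; not a Zoom SDK type.
interface SdkAdapter {
  init(): Promise<void>;
  getService(channel: string): ChannelService;
}

async function startChannel(
  sdk: SdkAdapter,
  channel: string,
  needsLogin: boolean,
  onStatus: (status: string) => void,
): Promise<ChannelService> {
  // 1. Initialize the SDK context first.
  await sdk.init();

  // 2. Register the listener before any action that could emit events.
  const service = sdk.getService(channel);
  service.onStatusChange(onStatus);

  // 3. Authenticate only where the channel requires it.
  if (needsLogin) {
    await service.login();
  }

  // 4. Open the UI; status transitions now reach onStatus.
  await service.open();
  return service;
}
```

Awaiting each step keeps the UI from opening before initialization or login has finished, and a failure in any step rejects the returned promise.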

## 4) Confirm Event/State Handling

- Track state by `engagementId`; do not assume there is only ever one engagement.
- Handle context-switch events without losing drafts or chat workflow state.
- Keep service/channel state isolated per active engagement.
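
One way to follow these rules is a small store keyed by `engagementId`. This is a sketch: `EngagementStore`, its methods, and the `draft` field are hypothetical app-side names, and you would call them from whichever SDK listeners report switch and end events.

```typescript
// Hypothetical per-engagement state; extend with your own workflow fields.
interface EngagementState {
  draft: string;
}

// Hypothetical app-side store; not part of the Zoom SDK.
class EngagementStore {
  private states = new Map<string, EngagementState>();
  private activeId: string | null = null;

  // On a context switch, reuse saved state or create a fresh entry.
  switchTo(engagementId: string): EngagementState {
    let state = this.states.get(engagementId);
    if (!state) {
      state = { draft: "" };
      this.states.set(engagementId, state);
    }
    this.activeId = engagementId;
    return state;
  }

  // Writes target an explicit id; unknown or ended engagements are ignored.
  saveDraft(engagementId: string, text: string): void {
    const state = this.states.get(engagementId);
    if (state) {
      state.draft = text;
    }
  }

  // Drop only the ended engagement; the others keep their state.
  end(engagementId: string): void {
    this.states.delete(engagementId);
    if (this.activeId === engagementId) {
      this.activeId = null;
    }
  }

  current(): EngagementState | undefined {
    return this.activeId === null ? undefined : this.states.get(this.activeId);
  }
}
```

Passing the id to `saveDraft` explicitly means a late update cannot overwrite the draft of whichever engagement happens to be active.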

## 5) Confirm Cleanup + Upgrade Posture

- End the channel session and release service resources cleanly.
- For iOS integrations, forward app lifecycle callbacks.
- Before upgrading, re-check the release notes for renamed or deprecated methods.
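
For the session cleanup item, one option is to record a teardown step each time a resource is acquired and run the steps in reverse. This is a sketch of a generic cleanup stack, not an SDK feature; `CleanupStack` is a hypothetical name and the steps would wrap your version's real end/release calls.

```typescript
type CleanupStep = () => void | Promise<void>;

// Hypothetical helper; not part of the Zoom SDK.
class CleanupStack {
  private steps: CleanupStep[] = [];

  // Call right after acquiring a resource (service, listener, session).
  add(step: CleanupStep): void {
    this.steps.push(step);
  }

  // Runs steps last-in first-out and collects errors instead of stopping.
  // Steps are removed as they run, so a second call is a no-op.
  async run(): Promise<unknown[]> {
    const errors: unknown[] = [];
    let step = this.steps.pop();
    while (step) {
      try {
        await step();
      } catch (err) {
        errors.push(err);
      }
      step = this.steps.pop();
    }
    return errors;
  }
}
```

If steps are added in startup order (release service, detach listeners, end session), the session ends while listeners are still attached, and the service is released last.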

## 6) Quick Probes

- Engagement context/status APIs return valid values.
- The start/end flow completes once, end to end, for the target channel.
- Listener callbacks fire on switch and end events and do not carry stale state.
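
These probes can be partly automated by logging listener callbacks during one test run and checking the log afterwards. The sketch below assumes a hypothetical `ProbeEvent` shape that your listeners fill in.

```typescript
// Hypothetical log entry written by your listeners; not an SDK payload.
interface ProbeEvent {
  type: "start" | "switch" | "end";
  engagementId: string;
}

// Returns a list of problems; an empty list means the probe passed.
function probeEventLog(events: ProbeEvent[]): string[] {
  const problems: string[] = [];
  const started = new Set<string>();
  let completed = false;

  for (const { type, engagementId } of events) {
    if (!engagementId) {
      problems.push(`${type}: missing engagementId`);
      continue;
    }
    if (type === "start") {
      started.add(engagementId);
    } else if (type === "end") {
      completed = completed || started.has(engagementId);
    }
  }

  if (!completed) {
    problems.push("no complete start/end flow");
  }
  return problems;
}
```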

## 7) Fast Decision Tree

- UI does not open -> invalid `entryId`/`apiKey`, or a missing step in the init/listener sequence.
- Events missing -> listener registered too late or detached unexpectedly.
- Rejoin/resume fails -> mismatch in lifecycle callbacks or in deep-link/scheme config.
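
The ordering causes behind the first two symptoms can be narrowed down from a trace of the app's own calls. A minimal sketch, assuming a single engagement and hypothetical `TraceStep` labels that you log next to the real SDK calls; it does not check credentials or rejoin config.

```typescript
// Hypothetical labels logged by the app; not SDK event names.
type TraceStep = "init" | "listen" | "open" | "end" | "detach";

// Flags ordering problems using the first occurrence of each step.
function diagnoseTrace(trace: TraceStep[]): string[] {
  const findings: string[] = [];
  const openAt = trace.indexOf("open");

  // True if the step ran, and ran before "open" when "open" is present.
  const ranBeforeOpen = (step: TraceStep): boolean => {
    const at = trace.indexOf(step);
    return at !== -1 && (openAt === -1 || at < openAt);
  };

  if (!ranBeforeOpen("init")) {
    findings.push("init missing or after open");
  }
  if (!ranBeforeOpen("listen")) {
    findings.push("listener missing or registered after open");
  }

  // A detach with no earlier "end" can drop the end event.
  const detachAt = trace.indexOf("detach");
  const endAt = trace.indexOf("end");
  if (detachAt !== -1 && (endAt === -1 || detachAt < endAt)) {
    findings.push("listener detached before engagement end");
  }
  return findings;
}
```

For example, `diagnoseTrace(["init", "open", "listen"])` returns `["listener missing or registered after open"]`.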

## 8) Source Checkpoints

### Official docs

- https://developers.zoom.us/docs/contact-center/web/
- https://developers.zoom.us/docs/contact-center/web/sdk-reference/

### Raw docs in repo

- `raw-docs/developers.zoom.us/docs/contact-center/web/`
