---
name: contact-center/web
description: "Zoom Contact Center SDK for Web. Use for web chat/video/campaign embeds, engagement event handling, app-context integrations, and Smart Embed postMessage workflows."
user-invocable: false
triggers:
  - "contact center web"
  - "zcc web sdk"
  - "getengagementcontext web"
  - "onengagementcontextchange"
  - "contact center smart embed"
  - "zcc-init-config-request"
---

# Zoom Contact Center SDK - Web

Official docs:
- https://developers.zoom.us/docs/contact-center/web/
- https://developers.zoom.us/docs/contact-center/web/sdk-reference/

## Quick Links

1. [concepts/lifecycle-and-events.md](concepts/lifecycle-and-events.md)
2. [examples/app-context-and-state.md](examples/app-context-and-state.md)
3. [references/web-reference-map.md](references/web-reference-map.md)
4. [troubleshooting/common-issues.md](troubleshooting/common-issues.md)

## Integration Modes

1. Contact Center App in Zoom client:
   - Zoom Apps SDK engagement APIs/events.

2. External website embed:
   - Campaign SDK/web scripts (`zoomCampaignSdk` pattern).
   - Video client initialization pattern.

3. Smart Embed:
   - iframe + `postMessage` event contract.

## Hard Guardrails

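- For the campaign SDK, gate all calls behind the `zoomCampaignSdk:ready` event.
- Persist state keyed by `engagementId`.
- Expect the engagement context to switch and the app to run in the background; do not assume a single active engagement.
- Validate Content Security Policy (CSP) and allow-list settings before debugging application logic.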
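The ready-gating and per-engagement state guardrails can be sketched as follows, listening for the `zoomCampaignSdk:ready` event on `window` and assuming that state is JSON-serializable. `createReadyGate`, `createEngagementStore`, and the storage key prefix are hypothetical names, not SDK APIs.

```typescript
// Structural subset of EventTarget (`window` receives the ready event).
interface ReadyTarget {
  addEventListener(type: string, listener: () => void, options?: { once?: boolean }): void;
}

// Hypothetical helper: queues calls until the SDK is ready, then runs them in order.
function createReadyGate(target: ReadyTarget): (call: () => void) => void {
  let ready = false;
  const pending: Array<() => void> = [];

  target.addEventListener(
    "zoomCampaignSdk:ready",
    () => {
      ready = true;
      // splice(0) empties the queue and returns the queued calls.
      pending.splice(0).forEach((call) => call());
    },
    { once: true },
  );

  return (call) => {
    if (ready) call();
    else pending.push(call);
  };
}

// Structural subset of the Web Storage API (localStorage, sessionStorage).
interface KeyValueStorage {
  getItem(key: string): string | null;
  setItem(key: string, value: string): void;
}

// Hypothetical helper: keeps one state record per engagementId.
function createEngagementStore<T>(storage: KeyValueStorage, initial: () => T) {
  // Hypothetical key prefix.
  const keyFor = (engagementId: string): string => `zcc:engagement:${engagementId}`;

  return {
    // Returns saved state, or a fresh initial value for an unseen engagement.
    load(engagementId: string): T {
      const raw = storage.getItem(keyFor(engagementId));
      return raw === null ? initial() : (JSON.parse(raw) as T);
    },
    save(engagementId: string, state: T): void {
      storage.setItem(keyFor(engagementId), JSON.stringify(state));
    },
  };
}
```

Create the gate before the ready event fires, otherwise queued calls never run. Save on every change and call `load` with the new `engagementId` when the context switches, so one engagement's state never leaks into another.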

## Chaining

- For in-client app APIs and auth flows: [../../zoom-apps-sdk/SKILL.md](../../zoom-apps-sdk/SKILL.md)
- For identity and OAuth: [../../oauth/SKILL.md](../../oauth/SKILL.md)
- For cobrowse workflows: [../../cobrowse-sdk/SKILL.md](../../cobrowse-sdk/SKILL.md)

## Operations

- [RUNBOOK.md](RUNBOOK.md) - 5-minute preflight and debugging checklist.
