# Web Lifecycle and Event Model

## Contact Center App Runtime (Zoom Client)

1. Configure SDK capabilities.
2. Read the running context.
3. Read the engagement context and status.
4. Subscribe to:
   - `onEngagementContextChange`
   - `onEngagementStatusChange`
   - variable change events (optional)
5. Maintain engagement-scoped state.
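
The steps above can be sketched as a single startup function. This is a minimal sketch against a small `ContactCenterSdk` adapter. The `config` options, the capability strings, `addEventListener`, and the payload fields follow the Contact Center web example.

```typescript
// Payload shapes, limited to the fields this sketch reads.
interface EngagementContext {
  engagementContext: { engagementId: string };
}
interface EngagementStatus {
  engagementStatus: { state: string };
}

// Adapter around the real SDK object.
interface ContactCenterSdk {
  config(options: { version: string; capabilities: string[] }): Promise<unknown>;
  getRunningContext(): Promise<unknown>;
  getEngagementContext(): Promise<EngagementContext>;
  getEngagementStatus(): Promise<EngagementStatus>;
  addEventListener(event: "onEngagementContextChange", handler: (ctx: EngagementContext) => void): void;
  addEventListener(event: "onEngagementStatusChange", handler: (status: EngagementStatus) => void): void;
}

interface AppState {
  runningContext: unknown;
  activeEngagementId: string;
  statusById: Map<string, string>;
}

async function startApp(sdk: ContactCenterSdk): Promise<AppState> {
  // Step 1: request capabilities.
  await sdk.config({
    version: "0.16.0",
    capabilities: [
      "getRunningContext",
      "getEngagementContext",
      "getEngagementStatus",
      "onEngagementContextChange",
      "onEngagementStatusChange",
    ],
  });

  // Steps 2 and 3: read the initial snapshot.
  const context = await sdk.getRunningContext();
  const initial = await sdk.getEngagementContext();
  const status = await sdk.getEngagementStatus();
  const initialId = initial.engagementContext.engagementId;

  const app: AppState = {
    runningContext: context,
    activeEngagementId: initialId,
    statusById: new Map<string, string>([[initialId, status.engagementStatus.state]]),
  };

  // Steps 4 and 5: track the active engagement and each engagement's status.
  sdk.addEventListener("onEngagementContextChange", (ctx) => {
    app.activeEngagementId = ctx.engagementContext.engagementId;
  });
  sdk.addEventListener("onEngagementStatusChange", (next) => {
    app.statusById.set(app.activeEngagementId, next.engagementStatus.state);
  });

  return app;
}
```

Storing status per engagement means a context switch only changes the active ID and leaves data for other engagements intact.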

## Web Campaign SDK Runtime

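1. Load the SDK script with your API key.
2. Wait for the `zoomCampaignSdk:ready` event before calling the SDK.
3. Call methods as needed:
   - `open`
   - `close`
   - `show`
   - `hide`
   - `endChat`
4. Subscribe to SDK events, and unsubscribe when the handlers are no longer needed.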
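
One way to respect the ready gate is to queue calls until `zoomCampaignSdk:ready` fires. In this minimal sketch, the event name and the five method names come from this page. The `createCampaignController` helper is the sketch's own.

```typescript
// The SDK methods listed above.
interface CampaignSdk {
  open(): void;
  close(): void;
  show(): void;
  hide(): void;
  endChat(): void;
}

// Anything that can deliver the ready event (window in a browser).
interface ReadySource {
  addEventListener(type: string, listener: () => void): void;
}

// Hypothetical helper that defers SDK calls until the SDK is ready.
function createCampaignController(events: ReadySource, getSdk: () => CampaignSdk) {
  let sdk: CampaignSdk | null = null;
  const pending: Array<(ready: CampaignSdk) => void> = [];

  events.addEventListener("zoomCampaignSdk:ready", () => {
    const ready = getSdk();
    sdk = ready;
    // Run queued actions in the order they were requested.
    for (const action of pending.splice(0)) action(ready);
  });

  // Runs the action now if ready, otherwise queues it.
  function whenReady(action: (ready: CampaignSdk) => void): void {
    if (sdk) action(sdk);
    else pending.push(action);
  }

  return { whenReady };
}
```

Create the controller before the script finishes loading; a listener added after the ready event has fired never runs, so queued calls would stay pending.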

## Video Client Runtime

1. Create the video client.
2. Initialize it with an entry identifier and optional metadata.
3. Start video.
4. Handle `video-start` and `video-end` events.
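
The sequence above might look like the following minimal sketch. The `video-start` and `video-end` event names come from this page. The `VideoClient` interface and the `startVideoSession` helper are the sketch's own.

```typescript
// The client surface this sketch uses.
interface VideoClient {
  init(options: { entryId: string }): Promise<void>;
  startVideo(): Promise<void>;
  on(event: "video-start" | "video-end", handler: () => void): void;
}

type VideoState = "active" | "ended";

// Hypothetical helper: createClient wraps however the client is constructed.
async function startVideoSession(
  createClient: () => VideoClient,
  entryId: string,
  onStateChange: (state: VideoState) => void,
): Promise<VideoClient> {
  const client = createClient();
  await client.init({ entryId });

  // Attach handlers before starting.
  client.on("video-start", () => onStateChange("active"));
  client.on("video-end", () => onStateChange("ended"));

  await client.startVideo();
  return client;
}
```

The sketch registers the step 4 handlers before the step 3 call on purpose, following the Contact Center lifecycle pattern of registering listeners before starting the flow.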

## Smart Embed Runtime

1. Load the Smart Embed iframe.
2. Listen for `message` events from the iframe, and check each event's origin before acting on it.
3. Respond to initialization, search, and control requests.
4. Map engagement and contact data to CRM or app entities.
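
Steps 2 and 3 above can be sketched as an origin-checked message router. The `createMessageRouter` helper is the sketch's own; substitute the documented message types (such as `zcc-init-config-request` and `zcc-init-config-response`) and iframe origin.

```typescript
// The subset of a browser MessageEvent that the router reads.
interface EmbedMessage {
  origin: string;
  data: unknown;
}

type RequestHandler = (message: unknown) => unknown;
type Reply = (message: unknown, targetOrigin: string) => void;

// Hypothetical helper: dispatches iframe requests to handlers by message type.
function createMessageRouter(
  allowedOrigin: string,
  handlers: Map<string, RequestHandler>,
  reply: Reply,
): (event: EmbedMessage) => void {
  return (event) => {
    // Ignore messages from any other origin.
    if (event.origin !== allowedOrigin) return;
    if (typeof event.data !== "object" || event.data === null) return;

    // Dispatch on the message type.
    const { type } = event.data as { type?: unknown };
    if (typeof type !== "string") return;

    const handler = handlers.get(type);
    if (!handler) return;

    // Each handler returns the full response message to send back.
    reply(handler(event.data), allowedOrigin);
  };
}
```

In a browser, pass the returned function to `window.addEventListener("message", ...)` and implement `reply` with the iframe's `contentWindow.postMessage`. Using the exact origin as `targetOrigin`, rather than `"*"`, keeps contact data from reaching an unexpected page.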

## State Strategy

- Key all session data by `engagementId`.
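- Keep event handlers re-entrant and idempotent, so a repeated or overlapping event does not corrupt state.
- Treat the `end` status as the cleanup boundary: release the data stored for that `engagementId`.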
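
These three rules can be combined in a small store. In this minimal sketch, `engagementId` and the `end` status come from this page. The `EngagementStore` class and its fields are hypothetical.

```typescript
// Hypothetical per-engagement data.
interface Session {
  status: string;
  notes: string;
}

class EngagementStore {
  private readonly sessions = new Map<string, Session>();
  // Engagements that have already ended.
  private readonly ended = new Set<string>();
  private readonly onCleanup: (engagementId: string) => void;

  constructor(onCleanup: (engagementId: string) => void) {
    this.onCleanup = onCleanup;
  }

  applyStatus(engagementId: string, status: string): void {
    // Drop duplicate or late events for an engagement that already ended.
    if (this.ended.has(engagementId)) return;

    if (status === "end") {
      // Mark as ended first so a nested call from onCleanup is a no-op.
      this.ended.add(engagementId);
      this.sessions.delete(engagementId);
      this.onCleanup(engagementId);
      return;
    }

    // Overwriting the status is idempotent, and existing notes are kept.
    const notes = this.sessions.get(engagementId)?.notes ?? "";
    this.sessions.set(engagementId, { status, notes });
  }

  setNotes(engagementId: string, notes: string): void {
    const session = this.sessions.get(engagementId);
    if (session) session.notes = notes;
  }

  get(engagementId: string): Session | undefined {
    return this.sessions.get(engagementId);
  }
}
```

The `ended` set grows with every engagement, so a long-lived page may need to cap or expire it.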

