# Web Example: Engagement-Aware State

```javascript
// Zoom SDK APIs and events requested for this example.
const capabilities = [
  "getRunningContext",
  "getEngagementContext",
  "getEngagementStatus",
  "onEngagementContextChange",
  "onEngagementStatusChange",
];

await zoomSdk.config({ version: "0.16.0", capabilities });

// Id of the active engagement; "" means none is known.
let currentEngagementId = "";
// Per-engagement draft state, keyed by engagement id.
const stateByEngagement = new Map();

/**
 * Look up the state stored for an engagement, creating an empty one on first use.
 * @param id - Engagement id used as the key in `stateByEngagement`.
 * @returns The entry stored in `stateByEngagement` for `id`.
 */
function ensureState(id) {
  if (stateByEngagement.has(id)) return stateByEngagement.get(id);

  const initialState = { notes: "", formDraft: {} };
  stateByEngagement.set(id, initialState);
  return initialState;
}

/**
 * Fetch the engagement context and status, then render them.
 * The result is discarded if a different engagement became active while the
 * requests were in flight.
 * @returns {Promise<void>} Rejects if either SDK call rejects.
 */
async function hydrate() {
  const idBeforeFetch = currentEngagementId;
  const [ctx, status] = await Promise.all([
    zoomSdk.callZoomApi("getEngagementContext"),
    zoomSdk.callZoomApi("getEngagementStatus"),
  ]);
  const fetchedId = ctx?.engagementContext?.engagementId || "";

  // The active id moved to another engagement during the await; keep the newer value.
  const isStale =
    currentEngagementId !== idBeforeFetch && currentEngagementId !== fetchedId;
  if (isStale) return;

  currentEngagementId = fetchedId;
  if (currentEngagementId) ensureState(currentEngagementId);
  render(currentEngagementId, status?.engagementStatus?.state);
}

// Track the engagement named in the event, give it a state entry, and re-render.
zoomSdk.addEventListener(
  "onEngagementContextChange",
  function handleContextChange(event) {
    const context = event?.engagementContext;
    const nextId = context?.engagementId || "";

    currentEngagementId = nextId;
    if (nextId) {
      ensureState(nextId);
    }
    render(nextId);
  },
);

zoomSdk.addEventListener("onEngagementStatusChange", (evt) => {
  const state = evt?.engagementStatus?.state;
  if (state === "end" && currentEngagementId) {
    stateByEngagement.delete(currentEngagementId);
  }
  render(currentEngagementId, state);
});

// Initial load; log failures instead of leaving an unhandled rejection.
hydrate().catch((err) => {
  console.error("Failed to hydrate engagement state", err);
});
```

## Campaign SDK Ready Gate

```javascript
// Call show() only after the ready event fires and the SDK object is present.
window.addEventListener("zoomCampaignSdk:ready", function showCampaign() {
  const campaignSdk = window.zoomCampaignSdk;
  if (campaignSdk) {
    campaignSdk.show();
  }
});
```

