# Web Reference Map

Primary docs:
- https://developers.zoom.us/docs/contact-center/web/get-started/
- https://developers.zoom.us/docs/contact-center/web/chat/
- https://developers.zoom.us/docs/contact-center/web/video/
- https://developers.zoom.us/docs/contact-center/web/campaigns/
- https://developers.zoom.us/docs/contact-center/web/sdk-reference/
- https://developers.zoom.us/docs/contact-center/smart-embed/

## Engagement APIs/Events (Contact Center App)

- `getEngagementContext`
- `getEngagementStatus`
- `onEngagementContextChange`
- `onEngagementStatusChange`
- `onEngagementVariableValueChange`
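
The `get*` calls and `on*Change` events pair naturally: read a snapshot once, then stay current through events. A minimal sketch to run after `zoomSdk.config(...)` has listed these capabilities; the getters go through `callZoomApi` and the events through `addEventListener`. The interfaces and `trackEngagement` are the example's own helpers.

```typescript
// Only the fields this example reads.
interface EngagementContext { engagementId: string }
interface EngagementStatus { state: string }

// The parts of zoomSdk used here; API and event names match the list above.
interface EngagementApi {
  callZoomApi(name: "getEngagementContext"): Promise<{ engagementContext?: EngagementContext }>;
  callZoomApi(name: "getEngagementStatus"): Promise<{ engagementStatus?: EngagementStatus }>;
  addEventListener(
    name: "onEngagementContextChange",
    cb: (evt: { engagementContext?: EngagementContext }) => void,
  ): void;
  addEventListener(name: "onEngagementStatusChange", cb: () => void): void;
}

// Hypothetical app-side view of the current engagement.
interface EngagementView {
  context?: EngagementContext;
  status?: EngagementStatus;
}

// Hypothetical helper: returns a view object that events keep mutating.
async function trackEngagement(api: EngagementApi): Promise<EngagementView> {
  const view: EngagementView = {};

  // Subscribe first so changes that arrive during the fetch are not missed.
  api.addEventListener("onEngagementContextChange", (evt) => {
    view.context = evt?.engagementContext;
  });
  api.addEventListener("onEngagementStatusChange", async () => {
    const res = await api.callZoomApi("getEngagementStatus");
    view.status = res?.engagementStatus;
  });

  const [ctx, status] = await Promise.all([
    api.callZoomApi("getEngagementContext"),
    api.callZoomApi("getEngagementStatus"),
  ]);

  // Use the snapshot only where no event has already supplied a value.
  if (view.context === undefined) view.context = ctx?.engagementContext;
  if (view.status === undefined) view.status = status?.engagementStatus;
  return view;
}
```

Subscribing before fetching, and preferring event data over the snapshot, keeps a slow getter from overwriting a value that an event delivered in the meantime.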

## Campaign SDK Events

- `open`
- `close`
- `show`
- `hide`
- `engagement_started`
- `engagement_ended`
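
These six events form three on/off pairs, so one small reducer can mirror them in page state. A minimal sketch that keeps one flag per pair. `WidgetState` and `reduceWidget` are hypothetical.

```typescript
type CampaignEvent =
  | "open" | "close"
  | "show" | "hide"
  | "engagement_started" | "engagement_ended";

// Hypothetical state: one flag per event pair.
interface WidgetState { open: boolean; visible: boolean; engaged: boolean }

// Hypothetical helper: returns a new state with one flag updated.
function reduceWidget(state: WidgetState, event: CampaignEvent): WidgetState {
  switch (event) {
    case "open": return { ...state, open: true };
    case "close": return { ...state, open: false };
    case "show": return { ...state, visible: true };
    case "hide": return { ...state, visible: false };
    case "engagement_started": return { ...state, engaged: true };
    case "engagement_ended": return { ...state, engaged: false };
  }
}
```

Tracking the flags separately avoids treating `close` as the end of an engagement; only `engagement_ended` clears `engaged` here.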

## Campaign SDK Methods

- `open()`
- `close()`
- `show()`
- `hide()`
- `endChat()`
- `waitForInit()`
- `waitForReady()`
- `updateUserContext()`
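
UI calls should be gated on SDK readiness. A minimal sketch that awaits `waitForReady()` before calling the other methods. Both helper functions are the example's own.

```typescript
// Method names match the list above.
interface CampaignControls {
  waitForReady(): Promise<void>;
  show(): void;
  open(): void;
  close(): void;
  endChat(): void;
}

// Hypothetical helper: waits for readiness, then shows and opens the widget.
async function openChatWhenReady(sdk: CampaignControls): Promise<void> {
  await sdk.waitForReady();
  sdk.show();
  sdk.open();
}

// Hypothetical helper: ends the chat before closing the widget.
async function endAndClose(sdk: CampaignControls): Promise<void> {
  await sdk.waitForReady();
  sdk.endChat();
  sdk.close();
}
```

Awaiting readiness inside each helper keeps these calls from running before the SDK is ready.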

## Video Client Events

- `video-start`
- `video-end`
- `notification-join-call`
- `video-click-end`
- `video-force-end`
- `task-created`

## Smart Embed Event Surface

- Initialization and configuration events (`zcc-init-config-request`, `zcc-init-config-response`)
- Engagement and channel events
- Contact search request/response exchanges
- Resize and interaction events

