# Web Common Issues

## `zoomCampaignSdk` Is Undefined

Cause:
- SDK methods are called before the `zoomCampaignSdk:ready` event fires.

Fix:
- Wait for `zoomCampaignSdk:ready` before calling SDK methods.
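
A minimal sketch of this fix queues SDK calls until the event fires. It assumes the event is dispatched on `window` and the SDK is exposed as `window.zoomCampaignSdk`; `createSdkGate` and `whenReady` are hypothetical helper names.

```javascript
// Hypothetical helper: defers tasks until `zoomCampaignSdk:ready` fires.
// Assumption: `target` (normally `window`) receives the event and holds the SDK.
function createSdkGate(target) {
  let ready = false;
  const pending = [];

  target.addEventListener(
    "zoomCampaignSdk:ready",
    () => {
      ready = true;
      // Empty the queue and run each deferred task in order.
      pending.splice(0).forEach((task) => task(target.zoomCampaignSdk));
    },
    { once: true }
  );

  // Runs the task immediately if ready, otherwise queues it.
  return function whenReady(task) {
    if (ready) {
      task(target.zoomCampaignSdk);
    } else {
      pending.push(task);
    }
  };
}
```

Call `createSdkGate(window)` before the SDK script loads. A listener registered after the event has fired never runs.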

## Widget Does Not Load

Cause:
- The Content Security Policy (CSP) or the domain allow list blocks script loading or network requests.

Fix:
- Add the blocked origins to the CSP headers and to the Marketplace domain allow list.
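
To find which origins the CSP rejects, one option is the browser's standard `securitypolicyviolation` event. This is a diagnostic sketch; `trackCspViolations` and `toSource` are hypothetical helper names.

```javascript
// Hypothetical helper: reduces a blocked URI to its origin.
// Non-URL values such as "inline" or "eval" are returned unchanged.
function toSource(blockedURI) {
  try {
    const { origin } = new URL(blockedURI);
    return origin === "null" ? blockedURI : origin;
  } catch {
    return blockedURI;
  }
}

// Hypothetical helper: collects blocked sources, grouped by CSP directive.
function trackCspViolations(doc) {
  const blocked = new Map();

  doc.addEventListener("securitypolicyviolation", (event) => {
    const directive = event.effectiveDirective;
    if (!blocked.has(directive)) {
      blocked.set(directive, new Set());
    }
    blocked.get(directive).add(toSource(event.blockedURI));
  });

  return blocked;
}
```

Call `trackCspViolations(document)` before loading the widget, then inspect the returned map. It reports CSP violations only, so check the Marketplace allow list separately.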

## App Context Header Missing in PWA

Cause:
- The PWA path does not consistently provide the `x-zoom-app-context` header.

Fix:
- Call `getAppContext()` to obtain the context token, then decrypt it on the backend.
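
A minimal sketch of the fallback, assuming `getAppContext()` resolves to an object with a `context` string. The `/api/app-context` route, both function names, the request shape, and the `decrypt` callback are hypothetical; decryption itself is left to your backend.

```javascript
// Client side (hypothetical helper): forwards the context token to the backend.
async function sendAppContext(sdk, fetchFn) {
  // Assumption: the response carries the token in a `context` field.
  const { context } = await sdk.getAppContext();
  const response = await fetchFn("/api/app-context", { // hypothetical route
    method: "POST",
    headers: { "Content-Type": "application/json" },
    body: JSON.stringify({ context }),
  });
  if (!response.ok) {
    throw new Error(`App context exchange failed: ${response.status}`);
  }
  return response.json();
}

// Server side (hypothetical helper): prefers the header, falls back to the body.
// Assumption: header names are lowercase and the JSON body is already parsed.
function resolveAppContext(req, decrypt) {
  const token = req.headers["x-zoom-app-context"] || req.body?.context;
  if (!token) {
    throw new Error("No app context token in header or body");
  }
  return decrypt(token); // hypothetical backend decryption callback
}
```

Decrypting on the backend keeps the decryption secret out of browser code.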

## Engagement Data Gets Overwritten

Cause:
- State is stored under one global key instead of per `engagementId`, so each engagement overwrites the previous one.

Fix:
- Persist and restore state under a key derived from `engagementId`.
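
One way to do this is a thin wrapper over a Web Storage object such as `sessionStorage`. In this sketch, `createEngagementStore` and the `engagement:` key prefix are hypothetical, and state is assumed to be JSON-serializable.

```javascript
// Hypothetical helper: isolates state per `engagementId`.
// Assumption: `storage` implements getItem, setItem, and removeItem.
function createEngagementStore(storage) {
  const keyFor = (engagementId) => {
    // Reject missing IDs so engagements never share an "undefined" key.
    if (!engagementId) {
      throw new Error("engagementId is required");
    }
    return `engagement:${engagementId}`; // hypothetical prefix
  };

  return {
    save(engagementId, state) {
      storage.setItem(keyFor(engagementId), JSON.stringify(state));
    },
    // Returns `fallback` when nothing is stored for this engagement.
    load(engagementId, fallback = {}) {
      const raw = storage.getItem(keyFor(engagementId));
      return raw === null ? fallback : JSON.parse(raw);
    },
    clear(engagementId) {
      storage.removeItem(keyFor(engagementId));
    },
  };
}
```

Save the current engagement before switching, load the next one after switching, and clear an entry once its engagement ends.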

## Smart Embed Events Not Received

Cause:
- The `postMessage` listener's origin or message-type filter is missing or incorrect.

Fix:
- Validate each message's origin and type, and respond to the required init and search events.
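
A minimal sketch of strict message handling. It assumes each message is an object with a string `type` field; `createMessageListener`, `allowedOrigins`, and `handlers` are hypothetical, and the real origin and event type names must come from the Smart Embed documentation.

```javascript
// Hypothetical helper: builds a `message` listener with origin and type checks.
// `allowedOrigins` is a Set of exact origins; `handlers` is a Map of type to function.
function createMessageListener(allowedOrigins, handlers) {
  return function onMessage(event) {
    // Exact origin match: substring checks would accept look-alike domains.
    if (!allowedOrigins.has(event.origin)) return;

    // Assumption: payloads are objects with a string `type` field.
    const data = event.data;
    if (data === null || typeof data !== "object" || typeof data.type !== "string") return;

    const handler = handlers.get(data.type);
    if (!handler) return;

    // Reply only to the sender's origin, never to "*".
    const reply = handler(data);
    if (reply !== undefined && event.source) {
      event.source.postMessage(reply, event.origin);
    }
  };
}
```

Register the result with `window.addEventListener("message", ...)` before the embed loads so the init event is not missed.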

