---
name: debug-zoom-integration
description: Debug broken Zoom implementations quickly. Use when auth, webhooks, SDK joins, MCP transport, or real-time media workflows are failing and you need to isolate the layer before proposing a fix.
user-invocable: false
---

# Debug Zoom Integration

Use this skill when the user has already built a Zoom integration and it is failing.

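## Triage Order

Check the layers in this order. A fault in an earlier layer can surface as a symptom in a later one, so rule out each layer before moving on.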

1. Auth and app configuration
2. Request construction or event verification
3. SDK initialization or platform mismatch
4. Media and session behavior
5. MCP transport and capability assumptions
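
The ordering above can be sketched as a walk that stops at the first failing layer, with a webhook signature check standing in for layer 2. The layer keys, function names, and sample values are hypothetical. The signing scheme (HMAC-SHA256 over `v0:{timestamp}:{body}`, hex-encoded and prefixed with `v0=`) is an assumption to confirm against the webhooks reference.

```python
import hashlib
import hmac
import json
from typing import Callable, Mapping, Optional

# Hypothetical keys, one per triage layer, in triage order.
TRIAGE_ORDER = ("auth", "request_or_event", "sdk_init", "media_session", "mcp")


def first_failing_layer(checks: Mapping[str, Callable[[], bool]]) -> Optional[str]:
    """Run the supplied checks in triage order; return the first layer that fails."""
    for layer in TRIAGE_ORDER:
        check = checks.get(layer)  # Layers without a check are skipped.
        if check is not None and not check():
            return layer
    return None


def sign(secret: str, timestamp: str, body: bytes) -> str:
    """Assumed scheme: "v0=" + hex HMAC-SHA256 of "v0:{timestamp}:{body}"."""
    message = b"v0:" + timestamp.encode() + b":" + body
    return "v0=" + hmac.new(secret.encode(), message, hashlib.sha256).hexdigest()


def signature_ok(secret: str, timestamp: str, body: bytes, received: str) -> bool:
    """Compare the recomputed and received signatures in constant time."""
    return hmac.compare_digest(sign(secret, timestamp, body).encode(), received.encode())


# Hypothetical delivery: the sender signed the compact body.
raw_body = b'{"event":"example.event"}'
received = sign("example-secret", "1700000000", raw_body)

# Parsing and re-serializing adds a space after the colon, so the bytes differ.
reserialized = json.dumps(json.loads(raw_body)).encode()

layer = first_failing_layer({
    "auth": lambda: True,
    "request_or_event": lambda: signature_ok(
        "example-secret", "1700000000", reserialized, received
    ),
})
print(layer)  # request_or_event
```

Here auth passes and the walk stops at layer 2 because the handler hashed a re-serialized body instead of the bytes it received.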

## Evidence To Request

- Exact error text
- Platform and SDK/runtime
- Relevant request or payload sample
- What worked versus what failed
- Whether the issue is reproducible or intermittent
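
One way to track this checklist is a record that reports which items are still unanswered, so follow-up questions cover only the gaps. This is a minimal sketch; `Evidence`, its field names, and `missing_evidence` are hypothetical.

```python
from dataclasses import dataclass, fields
from typing import List, Optional


@dataclass
class Evidence:
    """Hypothetical record with one field per checklist item."""
    error_text: Optional[str] = None
    platform_and_sdk: Optional[str] = None
    request_sample: Optional[str] = None
    worked_vs_failed: Optional[str] = None
    reproducible: Optional[bool] = None  # False means intermittent.


def missing_evidence(evidence: Evidence) -> List[str]:
    """Return the names of fields that are unset or empty strings."""
    return [
        f.name
        for f in fields(evidence)
        if getattr(evidence, f.name) in (None, "")
    ]


gaps = missing_evidence(Evidence(error_text="<pasted error text>", reproducible=False))
print(gaps)  # ['platform_and_sdk', 'request_sample', 'worked_vs_failed']
```

The check tests for `None` or an empty string rather than falsiness, so `reproducible=False` counts as an answer.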

## Reference Routing

Once the failing layer is isolated, consult the skill that covers it:

- [oauth](../oauth/SKILL.md)
- [rest-api](../rest-api/SKILL.md)
- [webhooks](../webhooks/SKILL.md)
- [meeting-sdk](../meeting-sdk/SKILL.md)
- [video-sdk](../video-sdk/SKILL.md)
- [rtms](../rtms/SKILL.md)
- [zoom-mcp](../zoom-mcp/SKILL.md)

## Output

- Most likely failing layer
- Hypotheses ranked by likelihood
- Short fix plan
- Verification steps
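
These four parts could be assembled as sketched here, assuming each hypothesis carries a rough likelihood score used only for ordering. The `render_report` helper, the scores, and the sample findings are hypothetical.

```python
from typing import Sequence, Tuple


def render_report(
    layer: str,
    hypotheses: Sequence[Tuple[str, float]],
    fix_plan: Sequence[str],
    verification: Sequence[str],
) -> str:
    """Hypothetical helper: format the four output parts, likeliest hypothesis first."""
    ranked = sorted(hypotheses, key=lambda item: item[1], reverse=True)
    lines = [f"Most likely failing layer: {layer}", "Hypotheses:"]
    lines += [f"{rank}. {text}" for rank, (text, _) in enumerate(ranked, start=1)]
    lines += ["Fix plan:"] + [f"- {step}" for step in fix_plan]
    lines += ["Verification:"] + [f"- {step}" for step in verification]
    return "\n".join(lines)


# Hypothetical findings and scores, for illustration only.
report = render_report(
    layer="Auth and app configuration",
    hypotheses=[("App is missing a required scope", 0.3), ("Access token has expired", 0.6)],
    fix_plan=["Obtain a fresh access token"],
    verification=["Replay the failing request and confirm it succeeds"],
)
print(report)
```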
