---
name: debug-zoom
description: Debug a broken Zoom integration by isolating the failure point and routing to the right Zoom references. Use when auth, API, webhook, SDK, or MCP behavior is failing and you need a ranked hypothesis list plus verification steps.
argument-hint: "<symptoms, error, or failing flow>"
---

# /debug-zoom

> If you see unfamiliar placeholders or need to check which tools are connected, see [CONNECTORS.md](../../CONNECTORS.md).

Debug Zoom auth, API, webhook, SDK, or MCP issues without searching the entire documentation set.

## Usage

```text
/debug-zoom $ARGUMENTS
```

## Workflow

1. Identify the failing layer: auth, API request, webhook, SDK init, media/session behavior, or MCP transport.
2. Ask for the minimum missing evidence: exact error, platform, request/response, event payload, or code path.
3. Produce 2-4 plausible causes ranked by likelihood.
4. Route to the in-depth references in `skills/` that best match the failing layer.
5. Give a short verification plan so the user can confirm the fix.
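
Step 1 can be sketched as a simple keyword score over the reported symptoms. This is a minimal sketch, not how the skill itself classifies failures: `LAYER_HINTS`, `rank_layers`, and every keyword are hypothetical, and the keywords are not official Zoom error strings.

```python
# Hypothetical hints per layer; illustrative only, not official Zoom error strings.
LAYER_HINTS = {
    "auth": ["401", "token", "oauth", "scope", "redirect"],
    "api request": ["400", "404", "429", "rate limit", "endpoint"],
    "webhook": ["webhook", "event", "payload", "signature"],
    "sdk init": ["sdk", "init", "signature"],
    "media/session": ["audio", "video", "join", "session"],
    "mcp transport": ["mcp", "transport", "tool call"],
}


def rank_layers(symptoms: str) -> list[str]:
    """Hypothetical helper: return the layers with at least one hint match, best first."""
    text = symptoms.lower()
    # Score each layer by how many of its hints appear as substrings of the text.
    scores = {
        layer: sum(hint in text for hint in hints)
        for layer, hints in LAYER_HINTS.items()
    }
    matched = [layer for layer, score in scores.items() if score > 0]
    # sorted() is stable, so ties keep the order of LAYER_HINTS.
    return sorted(matched, key=lambda layer: -scores[layer])


print(rank_layers("Webhook signature check fails on every event"))
# ['webhook', 'sdk init']
```

An empty result or a tie at the top is a reasonable cue to move to step 2 and ask for more evidence before ranking causes.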

## Output

- Most likely failure layer
- Ranked hypotheses
- Targeted fix steps
- Verification checklist
- Relevant skill links
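
One way to keep these five items consistent is to treat them as a fixed structure. The sketch below is an assumption rather than a required format: `DebugReport`, its fields, the rendered layout, and the sample findings are hypothetical, while the 2-4 hypothesis limit comes from the workflow.

```python
from dataclasses import dataclass


@dataclass
class DebugReport:
    """Hypothetical container for the five output items."""

    layer: str
    hypotheses: list[str]  # Ordered from most to least likely.
    fix_steps: list[str]
    verification: list[str]
    skill_links: list[str]

    def __post_init__(self) -> None:
        # The workflow calls for 2-4 ranked causes.
        if not 2 <= len(self.hypotheses) <= 4:
            raise ValueError("expected 2-4 ranked hypotheses")

    def render(self) -> str:
        """Format the report with numbered, checkbox, and bullet lists."""
        lines = [f"Most likely failure layer: {self.layer}", "", "Ranked hypotheses:"]
        lines += [f"{i}. {h}" for i, h in enumerate(self.hypotheses, start=1)]
        lines += ["", "Targeted fix steps:"]
        lines += [f"{i}. {s}" for i, s in enumerate(self.fix_steps, start=1)]
        lines += ["", "Verification checklist:"]
        lines += [f"- [ ] {v}" for v in self.verification]
        lines += ["", "Relevant skill links:"]
        lines += [f"- {link}" for link in self.skill_links]
        return "\n".join(lines)


# Hypothetical findings for an auth failure.
report = DebugReport(
    layer="auth",
    hypotheses=["Access token expired", "App is missing a required scope"],
    fix_steps=["Request a fresh access token", "Review the app's granted scopes"],
    verification=["Retry the failing request and confirm it succeeds"],
    skill_links=["../setup-zoom-oauth/SKILL.md"],
)
print(report.render())
```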

## Related Skills

- [debug-zoom-integration](../debug-zoom-integration/SKILL.md)
- [setup-zoom-oauth](../setup-zoom-oauth/SKILL.md)
- [design-mcp-workflow](../design-mcp-workflow/SKILL.md)
