---
name: design-mcp-workflow
description: Design a Zoom MCP workflow for Claude. Use when deciding whether Zoom MCP fits a task, when planning tool-based AI workflows, or when separating MCP responsibilities from REST API responsibilities.
user-invocable: false
---

# Design MCP Workflow

Use this skill when the user wants Claude or another MCP-capable client to interact with Zoom through tool calls rather than through deterministic API code alone.

## Covers

- MCP fit assessment
- REST API vs MCP boundaries
- Hybrid architectures
- Connector expectations (transport, auth, and client capabilities)
- Whiteboard-specific MCP routing

## Workflow

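1. Decide whether the problem calls for agentic tooling (the model chooses tool calls at run time), deterministic automation (a fixed sequence of API calls), or both. Keep purely deterministic work in [rest-api](../rest-api/SKILL.md).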
2. Route MCP-only tasks to [zoom-mcp](../zoom-mcp/SKILL.md).
3. Route hybrid tasks to both [zoom-mcp](../zoom-mcp/SKILL.md) and [rest-api](../rest-api/SKILL.md).
4. If Whiteboard is central, route to [zoom-mcp/whiteboard](../zoom-mcp/whiteboard/SKILL.md).
5. Call out transport, auth, and client capability assumptions explicitly.
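
Steps 1 to 3 can be sketched as a small routing function. This is a minimal sketch: `Task`, its fields, and `route` are hypothetical names, and only the skill paths come from this file. Deterministic-only tasks go to `rest-api`.

```python
from dataclasses import dataclass

# Skill paths linked from the workflow steps.
ZOOM_MCP = "../zoom-mcp/SKILL.md"
REST_API = "../rest-api/SKILL.md"


@dataclass(frozen=True)
class Task:
    """Hypothetical summary of the step 1 classification."""

    agentic: bool
    deterministic: bool


def route(task: Task) -> list[str]:
    """Hypothetical helper: return the skills to load for a task."""
    if not (task.agentic or task.deterministic):
        raise ValueError("classify the task first (step 1)")

    skills = []
    if task.agentic:
        # MCP-only and hybrid tasks both need zoom-mcp (steps 2 and 3).
        skills.append(ZOOM_MCP)
    if task.deterministic:
        # Hybrid tasks also need rest-api (step 3).
        # Deterministic-only tasks go to rest-api without zoom-mcp.
        skills.append(REST_API)
    return skills


hybrid = route(Task(agentic=True, deterministic=True))
print(hybrid)  # ['../zoom-mcp/SKILL.md', '../rest-api/SKILL.md']
```

Modeling `agentic` and `deterministic` as two independent flags makes the hybrid case follow from setting both, with no separate branch.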

## Common Mistakes

- Using MCP for deterministic backend jobs that should stay in REST
- Treating MCP as a replacement for all API design
- Ignoring which transports the client supports and what auth the connection requires
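
One way to avoid the transport and auth mistake is to write the assumptions down and compare them before recommending MCP. This is a minimal sketch: `Capabilities`, `find_blockers`, and the transport and auth values are hypothetical, and they do not describe what Zoom's MCP server or any specific client supports.

```python
from dataclasses import dataclass


@dataclass(frozen=True)
class Capabilities:
    """Hypothetical record of what one side of the connection supports."""

    transports: frozenset[str]
    auth_methods: frozenset[str]


def find_blockers(client: Capabilities, server: Capabilities) -> list[str]:
    """Hypothetical helper: list the reasons the connection may not work."""
    checks = [
        ("transport", client.transports, server.transports),
        ("auth method", client.auth_methods, server.auth_methods),
    ]
    blockers = []
    for label, client_side, server_side in checks:
        if not client_side or not server_side:
            # An empty set means the assumption was never stated.
            blockers.append(f"{label} not stated")
        elif client_side.isdisjoint(server_side):
            # Both sides are known, but they have no option in common.
            blockers.append(f"no shared {label}")
    return blockers


# Assumed example values; confirm the real ones in the client and server docs.
client = Capabilities(frozenset({"stdio"}), frozenset({"oauth"}))
server = Capabilities(frozenset({"streamable-http"}), frozenset({"oauth"}))

blockers = find_blockers(client, server)
print(blockers)  # ['no shared transport']
```

Reporting an unstated capability as a blocker keeps a missing assumption from passing as a match.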
