# General Skill 5-Minute Preflight Runbook

Run these checks before you start deep debugging.

## Skill Doc Standard Note

- The skill entrypoint is `SKILL.md`.
- This runbook is a recommended operational convention, not a required skill file.
- SDK/API names can drift between versions; validate current names against the official docs or `raw-docs/` before release.

## 1) Confirm Integration Surface

- Use `general` as the routing hub: it maps the user's intent to the right product skill when a request could span several products.
- Confirm each use-case links to the correct chain of product skills.
- Complete this runbook before troubleshooting multi-product integrations.
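
A minimal sketch of the use-case check, assuming routing can be expressed as a table of use-case to skill chain. The skill names, use-case keys, and `chain_problems` helper are hypothetical; substitute the real skill directory names.

```python
# Hypothetical skill names; replace with the actual skill directory names.
KNOWN_SKILLS = {"oauth", "rest-api", "meeting-sdk", "video-sdk", "webhooks"}

# Hypothetical routing table: use-case -> ordered chain of product skills.
USE_CASE_CHAINS = {
    "schedule-and-embed-meeting": ["oauth", "rest-api", "meeting-sdk"],
    "custom-video-session": ["video-sdk", "webhooks"],
}


def chain_problems(chains, known_skills):
    """Return {use_case: [problems]} for empty chains or unknown skill names."""
    problems = {}
    for use_case, chain in chains.items():
        if not chain:
            problems[use_case] = ["empty chain"]
            continue
        unknown = [skill for skill in chain if skill not in known_skills]
        if unknown:
            problems[use_case] = [f"unknown skill: {skill}" for skill in unknown]
    return problems
```

This only catches empty chains and unknown names. Whether a chain is the right one for the use-case still needs a human review.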

## 2) Confirm Required Credentials

- Validate the OAuth model (User OAuth vs Server-to-Server OAuth) before implementation.
- Ensure each use-case documents its required scopes.
- Store credentials server-side; expose only short-lived tokens to clients.
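
A minimal server-side sketch for the Server-to-Server OAuth case: build the token request, then compare granted scopes with the scopes a use-case requires. The token URL, the `account_credentials` grant type, and the space-separated `scope` response field are assumptions to verify against current docs; both helper names are hypothetical.

```python
import base64
from urllib.parse import urlencode
from urllib.request import Request

# Assumption: token endpoint for Server-to-Server OAuth; verify against current docs.
TOKEN_URL = "https://zoom.us/oauth/token"


def build_s2s_token_request(account_id, client_id, client_secret):
    """Build (but do not send) the token request. Run this on the server only."""
    basic = base64.b64encode(f"{client_id}:{client_secret}".encode()).decode()
    # Assumption: grant type and parameter names.
    body = urlencode(
        {"grant_type": "account_credentials", "account_id": account_id}
    ).encode()
    headers = {
        "Authorization": f"Basic {basic}",
        "Content-Type": "application/x-www-form-urlencoded",
    }
    return Request(TOKEN_URL, data=body, headers=headers, method="POST")


def missing_scopes(token_response, required_scopes):
    """Return required scopes absent from the parsed token response, sorted."""
    # Assumption: granted scopes arrive as one space-separated `scope` string.
    granted = set(token_response.get("scope", "").split())
    return sorted(set(required_scopes) - granted)
```

A non-empty `missing_scopes` result surfaces a scope gap at preflight rather than as a failed API call later. A Server-to-Server access token acts for the account, so it is safest to keep it on the server as well.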

## 3) Confirm Lifecycle Order

1. Pick the product path (`REST`, `Meeting SDK`, `Video SDK`, `Apps SDK`, `Phone`, `Contact Center`, etc.).
2. Map the auth flow and required scopes.
3. Define the event model (`webhooks` or `websockets`) and correlation IDs.
4. Validate the deployment model and operational monitoring requirements.
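
The steps above can be sketched as an ordered check that reports the first unfinished step. `IntegrationPlan` and its fields are hypothetical, and the sketch assumes every plan needs at least one scope; relax that rule for auth flows that do not use OAuth scopes.

```python
from dataclasses import dataclass, field


@dataclass
class IntegrationPlan:
    """Hypothetical record of the decisions made in steps 1-4."""

    product: str = ""
    auth_flow: str = ""
    scopes: list = field(default_factory=list)
    event_model: str = ""
    correlation_ids: list = field(default_factory=list)
    deployment: str = ""
    monitoring: list = field(default_factory=list)


def first_incomplete_step(plan):
    """Return the number of the earliest unfinished step, or None if all pass."""
    checks = [
        (1, bool(plan.product)),
        # Assumption: an empty scope list means step 2 is not done.
        (2, bool(plan.auth_flow and plan.scopes)),
        (3, plan.event_model in {"webhooks", "websockets"}
            and bool(plan.correlation_ids)),
        (4, bool(plan.deployment and plan.monitoring)),
    ]
    return next((step for step, done in checks if not done), None)
```

Reporting only the earliest gap keeps the order intact, since the product choice constrains the auth flow and event model that follow.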

## 4) Confirm Event/State Handling

- State use-case assumptions explicitly when combining multiple products.
- Store cross-system identifiers (meeting, session, call, and engagement IDs) so events can be traced across products.
- Document the fallback behavior for API names or fields that drift between versions.
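
A minimal sketch that combines identifier capture with an explicit fallback, reading from `payload.object`, where meeting events carry their fields. The meeting ID is `payload.object.id`; take the names of other identifiers and of any fallbacks from the current docs.

```python
import logging

logger = logging.getLogger(__name__)

# Aliases: the preferred name comes first, fallbacks follow.
FIELD_ALIASES = {
    "meeting_id": ("id",),
}


def extract_ids(payload):
    """Return {canonical_name: id_string} for each identifier found in payload["object"]."""
    obj = payload.get("object") or {}
    record = {}
    for canonical, aliases in FIELD_ALIASES.items():
        for position, name in enumerate(aliases):
            if obj.get(name) is None:
                continue
            if position > 0:
                # Log fallback use so field drift is visible instead of silent.
                logger.warning("fallback field %s used for %s", name, canonical)
            record[canonical] = str(obj[name])
            break
    return record
```

Storing IDs as strings under one canonical name lets records from different products be joined even when one source sends a number and another sends text.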

## 5) Confirm Cleanup + Upgrade Posture

- Remove or update stale route links whenever skills are renamed or moved.
- Keep `.env` key references centralized in the environment variable reference docs.
- Refresh compatibility notes after each major SDK/API update.
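
One way to spot `.env` keys that escaped the central reference is to diff the keys mentioned in each doc against it. This sketch assumes keys share a `ZOOM_` prefix; that pattern and the `undocumented_env_keys` helper are hypothetical.

```python
import re

# Assumption: relevant keys are uppercase and start with ZOOM_.
ENV_KEY = re.compile(r"\bZOOM_[A-Z0-9_]+\b")


def undocumented_env_keys(reference_text, docs):
    """Return {doc_name: [keys]} for keys missing from the central reference.

    `docs` maps a document name to its text.
    """
    documented = set(ENV_KEY.findall(reference_text))
    result = {}
    for name, text in docs.items():
        extra = set(ENV_KEY.findall(text)) - documented
        if extra:
            result[name] = sorted(extra)
    return result
```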

## 6) Quick Probes

- The routing matrix still points to existing `SKILL.md` files.
- Each use-case includes at least one concrete implementation chain.
- OAuth and scope guidance matches the current Marketplace app model.
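
The routing-matrix probe can be automated. A minimal sketch, assuming the matrix uses inline Markdown links with paths relative to the document; the `broken_skill_links` helper is hypothetical.

```python
import re
from pathlib import Path

# Assumption: inline links such as [label](../some-skill/SKILL.md#anchor).
SKILL_LINK = re.compile(r"\]\(([^)\s#]*SKILL\.md)(?:#[^)]*)?\)")


def broken_skill_links(doc_path):
    """Return local SKILL.md link targets in doc_path that do not exist on disk."""
    doc = Path(doc_path)
    targets = SKILL_LINK.findall(doc.read_text(encoding="utf-8"))
    return [
        target
        for target in targets
        # Skip absolute URLs; resolve the rest relative to the document's folder.
        if "://" not in target and not (doc.parent / target).is_file()
    ]
```

An empty list means every matched link resolves. Reference-style links and bare paths in backticks are not matched by this pattern.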

## 7) Fast Decision Tree

- Unsure between Meeting SDK and Video SDK -> route by UX model (Zoom meeting UI -> Meeting SDK; fully custom session -> Video SDK).
- Need lowest-latency events -> use websockets; otherwise webhooks are acceptable.
- Scope/auth failures during execution -> pause and re-authorize with the correct app type and scopes.
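
The three rules above can be sketched as one function. The function name, flags, and return shape are hypothetical, and checking auth failures first is an assumption based on the "pause" instruction.

```python
def next_step(*, auth_or_scope_failure, wants_zoom_meeting_ui, needs_lowest_latency):
    """Hypothetical encoding of the decision tree; returns a routing decision."""
    # Assumption: an auth/scope failure blocks every other decision.
    if auth_or_scope_failure:
        return {"action": "pause-and-reauthorize"}
    return {
        "action": "proceed",
        # Route by UX model: Zoom meeting UI vs fully custom session.
        "sdk": "Meeting SDK" if wants_zoom_meeting_ui else "Video SDK",
        # Prefer websockets only when latency is the priority.
        "events": "websockets" if needs_lowest_latency else "webhooks",
    }
```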

## 8) Source Checkpoints

### Official docs

- https://developers.zoom.us/
- https://marketplace.zoom.us/
- https://devforum.zoom.us/

### Raw docs in repo

- `raw-docs/developers.zoom.us/docs/`
- `raw-docs/marketplacefront.zoom.us/sdk/`
