---
name: zoom-general
description: Cross-product Zoom reference skill. Use after the workflow is clear when you need shared platform guidance, app-model comparisons, authentication context, scopes, marketplace considerations, or API-vs-MCP routing.
user-invocable: false
triggers:
  - "zoom integration"
  - "getting started"
  - "which zoom sdk"
  - "zoom platform"
  - "choose zoom api"
  - "zoom scopes"
  - "marketplace"
  - "cross-product"
  - "apis vs mcp"
  - "api vs mcp"
---

# Zoom General (Cross-Product Skills)

Background reference for cross-product Zoom questions. Start with the workflow skills, then use this file for shared platform guidance and routing detail.

## How `zoom-general` Routes a Complex Developer Query

Use `zoom-general` as the classifier and chaining layer:

1. detect product signals in the query
2. pick one primary skill
3. attach secondary skills for auth, event, or deployment concerns
4. ask one short clarifier only when two routes match with similar confidence

Minimal implementation:

```ts
type SkillId =
  | 'zoom-general'
  | 'zoom-rest-api'
  | 'zoom-webhooks'
  | 'zoom-oauth'
  | 'zoom-meeting-sdk-web-component-view'
  | 'zoom-video-sdk'
  | 'zoom-mcp';

const hasAny = (q: string, words: string[]) => words.some((w) => q.includes(w));

function detectSignals(rawQuery: string) {
  const q = rawQuery.toLowerCase();
  return {
    meetingCustomUi: hasAny(q, ['zoom meeting', 'custom ui', 'component view', 'embed meeting']),
    customVideo: hasAny(q, ['video sdk', 'custom video session', 'peer-video-state-change']),
    restApi: hasAny(q, ['rest api', '/v2/', 'create meeting', 'list users', 's2s oauth']),
    webhooks: hasAny(q, ['webhook', 'x-zm-signature', 'event subscription', 'crc']),
    oauth: hasAny(q, ['oauth', 'pkce', 'token refresh', 'account_credentials']),
    mcp: hasAny(q, ['zoom mcp', 'agentic retrieval', 'tools/list', 'semantic meeting search']),
  };
}

function pickPrimarySkill(s: ReturnType<typeof detectSignals>): SkillId {
  if (s.meetingCustomUi) return 'zoom-meeting-sdk-web-component-view';
  if (s.mcp) return 'zoom-mcp';
  if (s.restApi) return 'zoom-rest-api';
  if (s.customVideo) return 'zoom-video-sdk';
  return 'zoom-general';
}

function buildChain(primary: SkillId, s: ReturnType<typeof detectSignals>): SkillId[] {
  const chain = [primary];
  if (s.oauth && !chain.includes('zoom-oauth')) chain.push('zoom-oauth');
  if (s.webhooks && !chain.includes('zoom-webhooks')) chain.push('zoom-webhooks');
  return chain;
}
```

Examples:

- `Create a meeting, configure webhooks, and handle OAuth token refresh` ->
  `zoom-rest-api -> zoom-oauth -> zoom-webhooks`
- `Build a custom video UI for a Zoom meeting on web` ->
  `zoom-meeting-sdk-web-component-view`

For the full TypeScript implementation and handoff contract, use
[references/routing-implementation.md](references/routing-implementation.md).

## Choose Your Path

| I want to... | Use this skill |
|--------------|----------------|
| Build a custom web UI around a real Zoom meeting | **[zoom-meeting-sdk-web-component-view](../meeting-sdk/web/component-view/SKILL.md)** |
| Build deterministic automation/configuration/reporting with explicit request control | **[zoom-rest-api](../rest-api/SKILL.md)** |
| Receive event notifications (HTTP push) | **[zoom-webhooks](../webhooks/SKILL.md)** |
| Receive event notifications (WebSocket, low-latency) | **[zoom-websockets](../websockets/SKILL.md)** |
| Embed Zoom meetings in my app | **[zoom-meeting-sdk](../meeting-sdk/SKILL.md)** |
| Build custom video experiences (Web, React Native, Flutter, Android, iOS, macOS, Unity, Linux) | **[zoom-video-sdk](../video-sdk/SKILL.md)** |
| Build an app that runs inside the Zoom client | **[zoom-apps-sdk](../zoom-apps-sdk/SKILL.md)** |
| Transcribe uploaded or stored media with AI Services Scribe | **[scribe](../scribe/SKILL.md)** |
| Access live audio/video/transcripts from meetings | **[zoom-rtms](../rtms/SKILL.md)** |
| Enable collaborative browsing for support | **[zoom-cobrowse-sdk](../cobrowse-sdk/SKILL.md)** |
| Build Contact Center apps and channel integrations | **[contact-center](../contact-center/SKILL.md)** |
| Build Virtual Agent web/mobile chatbot experiences | **[virtual-agent](../virtual-agent/SKILL.md)** |
| Build Zoom Phone integrations (Smart Embed, Phone API, webhooks, URI flows) | **[phone](../phone/SKILL.md)** |
| Build Team Chat apps and integrations | **[zoom-team-chat](../team-chat/SKILL.md)** |
| Build server-side integrations with Rivet (auth + webhooks + APIs) | **[rivet-sdk](../rivet-sdk/SKILL.md)** |
| Run browser/device/network preflight diagnostics before join | **[probe-sdk](../probe-sdk/SKILL.md)** |
| Add pre-built UI components for Video SDK | **[zoom-ui-toolkit](../ui-toolkit/SKILL.md)** |
| Implement OAuth authentication (all grant types) | **[zoom-oauth](../oauth/SKILL.md)** |
| Build AI-driven tool workflows (AI Companion/agents) over Zoom data | **[zoom-mcp](../zoom-mcp/SKILL.md)** |
| Build AI-driven Whiteboard workflows over Zoom Whiteboard MCP | **[zoom-mcp/whiteboard](../zoom-mcp/whiteboard/SKILL.md)** |
| Build enterprise AI systems with stable API core + AI tool layer | **[zoom-rest-api](../rest-api/SKILL.md)** + **[zoom-mcp](../zoom-mcp/SKILL.md)** |

## Planning Checkpoint: Rivet SDK (Optional)

When a user starts planning a server-side integration that combines auth + webhooks + API calls, ask this first:

- `Rivet SDK is a Node.js framework that bundles Zoom auth handling, webhook receivers, and typed API wrappers.`
- `Do you want to use Rivet SDK for faster scaffolding, or do you prefer a direct OAuth + REST implementation without Rivet?`

Routing after answer:

- If user chooses Rivet: chain `rivet-sdk` + `oauth` + `rest-api`.
- If user declines Rivet: chain `oauth` + `rest-api` (+ `webhooks` or product skill as needed).
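
The two branches above can be sketched as a small function. This is a minimal sketch: `planServerChain` and its parameters are hypothetical names, and optional product skills are left out for brevity.

```ts
type ServerSkill = 'rivet-sdk' | 'zoom-oauth' | 'zoom-rest-api' | 'zoom-webhooks';

// Hypothetical helper: turn the user's Rivet answer into a skill chain.
function planServerChain(useRivet: boolean, needsWebhooks: boolean): ServerSkill[] {
  // Rivet bundles webhook receivers, so no separate webhook skill is added here.
  if (useRivet) return ['rivet-sdk', 'zoom-oauth', 'zoom-rest-api'];

  const chain: ServerSkill[] = ['zoom-oauth', 'zoom-rest-api'];
  // Without Rivet, event handling needs its own skill.
  if (needsWebhooks) chain.push('zoom-webhooks');
  return chain;
}
```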

## Routing Rules

### SDK vs REST Routing Matrix (Hard Stop)

| User intent | Correct path | Do not route to |
|-------------|--------------|-----------------|
| Embed Zoom meeting in app UI | `zoom-meeting-sdk` | REST-only `join_url` flow |
| Build custom web UI for a real Zoom meeting | `zoom-meeting-sdk-web-component-view` | `zoom-video-sdk` |
| Build custom video UI/session app | `zoom-video-sdk` | Meeting SDK or REST meeting links |
| Get browser join links / manage meeting resources | `zoom-rest-api` | Meeting SDK join implementation |

Routing guardrails:

- If the user asks for SDK embed/join behavior, stay on the SDK path.
- If the prompt says **meeting** plus **custom UI/video/layout/embed**, prefer `zoom-meeting-sdk-web-component-view`.
- Use `zoom-video-sdk` only when the user is building a custom session product rather than a Zoom meeting.
- Use the REST path only for resource management, reporting, or link distribution, unless the user explicitly requests a mixed architecture.
- For executable classification/chaining logic and error handling, see [references/routing-implementation.md](references/routing-implementation.md).
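
The matrix reduces to three yes/no questions. The sketch below assumes the prompt has already been parsed into flags; `MeetingIntent`, its fields, and `routeSdkVsRest` are hypothetical names, and mixed architectures are not modeled.

```ts
type SdkRoute =
  | 'zoom-meeting-sdk'
  | 'zoom-meeting-sdk-web-component-view'
  | 'zoom-video-sdk'
  | 'zoom-rest-api';

// Hypothetical intent shape produced by an upstream classifier.
interface MeetingIntent {
  rendersInApp: boolean; // video or join UI appears inside the user's app
  realMeeting: boolean; // an actual Zoom meeting, not a custom session
  customWebUi: boolean; // the app supplies its own web layout
}

function routeSdkVsRest(intent: MeetingIntent): SdkRoute {
  // Nothing rendered in-app: resource management, reporting, or join links.
  if (!intent.rendersInApp) return 'zoom-rest-api';
  // In-app video that is not a Zoom meeting is a custom session product.
  if (!intent.realMeeting) return 'zoom-video-sdk';
  // A real meeting stays on the Meeting SDK path.
  return intent.customWebUi ? 'zoom-meeting-sdk-web-component-view' : 'zoom-meeting-sdk';
}
```

Checking `realMeeting` before `customWebUi` keeps a custom UI request for a real meeting from drifting to `zoom-video-sdk`.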

### API vs MCP Routing Matrix (Hard Stop)

| User intent | Correct path | Why |
|-------------|--------------|-----|
| Deterministic backend automation, account/user configuration, reporting, scheduled jobs | `zoom-rest-api` | Explicit request/response control and repeatable behavior |
| AI agent chooses tools dynamically, cross-platform AI tool interoperability | `zoom-mcp` | MCP is optimized for dynamic tool discovery and agentic workflows |
| Enterprise AI architecture (stable core + adaptive AI layer) | `zoom-rest-api + zoom-mcp` | APIs run core system actions; MCP exposes curated AI tools/context |

Routing guardrails:

- Do not replace deterministic backend APIs with MCP-only routing.
- Do not force raw REST-first routing when the task is AI-agent tool orchestration.
- Prefer hybrid routing when the user needs both stable automation and AI-driven interactions.
- The remote MCP server works over Streamable HTTP/SSE; use this path when the target client or agent supports MCP transports (for example, Claude or VS Code).
- Do not design per-tenant custom MCP endpoint provisioning; Zoom MCP endpoints are shared at instance/cluster level.
- Source: https://developers.zoom.us/docs/mcp/library/resources/apis-vs-mcp/
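
One way to encode these guardrails is to treat REST and MCP as independent switches, so the hybrid route falls out naturally. This is a minimal sketch: `Workload`, its fields, and `routeApiVsMcp` are hypothetical names.

```ts
type DataSkill = 'zoom-rest-api' | 'zoom-mcp';

// Hypothetical description of what the user needs.
interface Workload {
  deterministicJobs: boolean; // automation, configuration, reporting, scheduled jobs
  agentTooling: boolean; // an AI agent chooses tools dynamically
  clientSupportsMcp: boolean; // the client or agent speaks an MCP transport
}

function routeApiVsMcp(w: Workload): DataSkill[] {
  const useMcp = w.agentTooling && w.clientSupportsMcp;
  // Deterministic work always keeps REST.
  const useRest = w.deterministicJobs;

  const route: DataSkill[] = [];
  if (useRest) route.push('zoom-rest-api');
  if (useMcp) route.push('zoom-mcp');
  return route;
}
```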

### Ambiguity Resolution (Ask Before Routing)

When a prompt matches both API and MCP paths with similar confidence, ask one short clarifier before execution:

- `Do you want deterministic REST API automation, AI-agent MCP tooling, or a hybrid of both?`

Then route as:

- REST answer → `zoom-rest-api`
- MCP answer → `zoom-mcp`
- Hybrid answer → `zoom-rest-api + zoom-mcp`
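
"Similar confidence" needs a concrete threshold before it can be executed. The sketch below assumes each path has a score between 0 and 1; the `0.15` margin and the names `Decision`, `resolveAmbiguity`, and `routeFromAnswer` are hypothetical.

```ts
const CLARIFIER =
  'Do you want deterministic REST API automation, AI-agent MCP tooling, or a hybrid of both?';

type Decision = { kind: 'route'; skills: string[] } | { kind: 'ask'; question: string };

// Hypothetical helper; assumes at least one score is above zero.
// The 0.15 default margin is an assumed value to tune against real prompts.
function resolveAmbiguity(apiScore: number, mcpScore: number, margin = 0.15): Decision {
  const bothMatch = apiScore > 0 && mcpScore > 0;
  // Ask only when both paths match and neither clearly wins.
  if (bothMatch && Math.abs(apiScore - mcpScore) < margin) {
    return { kind: 'ask', question: CLARIFIER };
  }
  return { kind: 'route', skills: [apiScore >= mcpScore ? 'zoom-rest-api' : 'zoom-mcp'] };
}

// Hypothetical helper: map the user's reply to the routes listed above.
function routeFromAnswer(answer: 'rest' | 'mcp' | 'hybrid'): string[] {
  switch (answer) {
    case 'rest':
      return ['zoom-rest-api'];
    case 'mcp':
      return ['zoom-mcp'];
    case 'hybrid':
      return ['zoom-rest-api', 'zoom-mcp'];
  }
}
```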

### MCP Availability and Topology Notes

- Zoom-hosted MCP access is evolving; the docs describe a model in which Zoom exposes product-scoped MCP servers (for example, Meetings, Team Chat, and Whiteboard).
- Use `zoom-mcp` as the parent MCP entry point.
- Route Whiteboard-specific MCP requests to **[zoom-mcp/whiteboard](../zoom-mcp/whiteboard/SKILL.md)**.
- When a request is product-specific and MCP coverage exists, route to that MCP product surface first; otherwise use REST/SDK skills for deterministic implementation.
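
Because coverage is still changing, it helps to keep it in one lookup table. In this minimal sketch, the product keys, `MCP_SURFACES`, and `routeMcpRequest` are hypothetical, and the table contents are an assumption based on the examples above.

```ts
// Assumed coverage table; verify against the current Zoom MCP docs before relying on it.
const MCP_SURFACES = new Map<string, string>([
  ['meetings', 'zoom-mcp'],
  ['team-chat', 'zoom-mcp'],
  ['whiteboard', 'zoom-mcp/whiteboard'],
]);

// Hypothetical helper: prefer the product's MCP surface, else use the caller's REST/SDK skill.
function routeMcpRequest(product: string, fallbackSkill: string): string {
  return MCP_SURFACES.get(product) ?? fallbackSkill;
}
```

Apply this lookup only after the API vs MCP matrix has selected MCP, so deterministic jobs still stay on REST.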

### Webhooks vs WebSockets

Both deliver event notifications, but they differ in approach:

| Aspect | zoom-webhooks | zoom-websockets |
|--------|---------------|-----------------|
| Connection | HTTP POST to your endpoint | Persistent WebSocket |
| Latency | Higher | Lower |
| Security | Requires public endpoint | No exposed endpoint |
| Setup | Simpler | More complex |
| Best for | Most use cases | Real-time, security-sensitive |
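
Read as a decision rule, the table makes webhooks the default and WebSockets the exception. A minimal sketch, where `EventNeeds`, its fields, and `pickEventSkill` are hypothetical names:

```ts
type EventSkill = 'zoom-webhooks' | 'zoom-websockets';

// Hypothetical constraints gathered from the user.
interface EventNeeds {
  canExposePublicEndpoint: boolean;
  needsLowLatency: boolean;
}

function pickEventSkill(needs: EventNeeds): EventSkill {
  // WebSockets need no exposed endpoint and have lower latency.
  if (!needs.canExposePublicEndpoint || needs.needsLowLatency) return 'zoom-websockets';
  // Webhooks are simpler to set up and fit most use cases.
  return 'zoom-webhooks';
}
```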

## Common Use Cases

| Use Case | Description | Skills Needed |
|----------|-------------|---------------|
| [Meeting + Webhooks + OAuth Refresh](references/meeting-webhooks-oauth-refresh-orchestration.md) | Create a meeting, process real-time updates, and refresh OAuth tokens safely in one design | [zoom-rest-api](../rest-api/SKILL.md) + [zoom-oauth](../oauth/SKILL.md) + [zoom-webhooks](../webhooks/SKILL.md) |
| [Scribe Transcription Pipeline](use-cases/scribe-transcription-pipeline.md) | Transcribe uploaded files or S3 archives with AI Services Scribe using fast mode or batch jobs | [scribe](../scribe/SKILL.md) + optional [zoom-rest-api](../rest-api/SKILL.md) + optional [zoom-webhooks](../webhooks/SKILL.md) |
| [APIs vs MCP Routing](use-cases/apis-vs-mcp-routing.md) | Decide whether to route to deterministic Zoom APIs, AI-driven MCP, or a hybrid design | [zoom-rest-api](../rest-api/SKILL.md) and/or [zoom-mcp](../zoom-mcp/SKILL.md) |
| [Custom Meeting UI (Web)](use-cases/custom-meeting-ui-web.md) | Build a custom video UI for a real Zoom meeting in a web app using Meeting SDK Component View | [zoom-meeting-sdk-web-component-view](../meeting-sdk/web/component-view/SKILL.md) + [zoom-oauth](../oauth/SKILL.md) |
| [Meeting Automation](use-cases/meeting-automation.md) | Schedule, update, and delete meetings programmatically | [zoom-rest-api](../rest-api/SKILL.md) |
| [Meeting Bots](use-cases/meeting-bots.md) | Build bots that join meetings for AI/transcription/recording | [meeting-sdk/linux](../meeting-sdk/linux/SKILL.md) + [zoom-rest-api](../rest-api/SKILL.md) + optional [zoom-webhooks](../webhooks/SKILL.md) |
| [High-Volume Meeting Platform](use-cases/high-volume-meeting-platform.md) | Design distributed meeting creation and event processing with retries, queues, and reconciliation | [zoom-rest-api](../rest-api/SKILL.md) + [zoom-webhooks](../webhooks/SKILL.md) + [zoom-oauth](../oauth/SKILL.md) |
| [Recording & Transcription](use-cases/recording-transcription.md) | Download recordings and retrieve transcripts | [zoom-webhooks](../webhooks/SKILL.md) + [zoom-rest-api](../rest-api/SKILL.md) |
| [Recording Download Pipeline](use-cases/recording-download-pipeline.md) | Auto-download recordings to your own storage (S3, GCS, etc.) | [zoom-webhooks](../webhooks/SKILL.md) + [zoom-rest-api](../rest-api/SKILL.md) |
| [Real-Time Media Streams](use-cases/real-time-media-streams.md) | Access live audio, video, and transcripts via WebSocket | [zoom-rtms](../rtms/SKILL.md) + [zoom-webhooks](../webhooks/SKILL.md) |
| [In-Meeting Apps](use-cases/in-meeting-apps.md) | Build apps that run inside Zoom meetings | [zoom-apps-sdk](../zoom-apps-sdk/SKILL.md) + [zoom-oauth](../oauth/SKILL.md) |
| [React Native Meeting Embed](use-cases/react-native-meeting-embed.md) | Embed meetings into iOS/Android React Native apps | [zoom-meeting-sdk-react-native](../meeting-sdk/react-native/SKILL.md) + [zoom-oauth](../oauth/SKILL.md) |
| [Native Meeting SDK Multi-Platform Delivery](use-cases/native-meeting-sdk-multi-platform.md) | Align Android, iOS, macOS, and Unreal Meeting SDK implementations under one auth/version strategy | [zoom-meeting-sdk](../meeting-sdk/SKILL.md) + platform skills |
| [Native Video SDK Multi-Platform Delivery](use-cases/native-video-sdk-multi-platform.md) | Align Android, iOS, macOS, and Unity Video SDK implementations under one auth/version strategy | [zoom-video-sdk](../video-sdk/SKILL.md) + platform skills |
| [Electron Meeting Embed](use-cases/electron-meeting-embed.md) | Embed meetings into desktop Electron apps | [zoom-meeting-sdk-electron](../meeting-sdk/electron/SKILL.md) + [zoom-oauth](../oauth/SKILL.md) |
| [Flutter Video Sessions](use-cases/flutter-video-sessions.md) | Build custom mobile video sessions in Flutter | [zoom-video-sdk-flutter](../video-sdk/flutter/SKILL.md) + [zoom-oauth](../oauth/SKILL.md) |
| [React Native Video Sessions](use-cases/react-native-video-sessions.md) | Build custom mobile video sessions in React Native | [zoom-video-sdk-react-native](../video-sdk/react-native/SKILL.md) + [zoom-oauth](../oauth/SKILL.md) |
| [Immersive Experiences](use-cases/immersive-experiences.md) | Custom video layouts with Layers API | [zoom-apps-sdk](../zoom-apps-sdk/SKILL.md) |
| [Collaborative Apps](use-cases/collaborative-apps.md) | Real-time shared state in meetings | [zoom-apps-sdk](../zoom-apps-sdk/SKILL.md) |
| [Contact Center App Lifecycle and Context Switching](use-cases/contact-center-app-lifecycle-and-context-switching.md) | Build Contact Center apps that handle engagement events and multi-engagement state | [contact-center](../contact-center/SKILL.md) + [zoom-apps-sdk](../zoom-apps-sdk/SKILL.md) |
| [Virtual Agent Campaign Web and Mobile Wrapper](use-cases/virtual-agent-campaign-web-mobile-wrapper.md) | Deliver one campaign-driven bot flow across web and native mobile wrappers | [virtual-agent](../virtual-agent/SKILL.md) + [contact-center](../contact-center/SKILL.md) |
| [Virtual Agent Knowledge Base Sync Pipeline](use-cases/virtual-agent-knowledge-base-sync-pipeline.md) | Sync external knowledge content into Zoom Virtual Agent using web sync or custom API connectors | [virtual-agent](../virtual-agent/SKILL.md) + [zoom-rest-api](../rest-api/SKILL.md) + [zoom-oauth](../oauth/SKILL.md) |
| [Zoom Phone Smart Embed CRM Integration](use-cases/zoom-phone-smart-embed-crm.md) | Build CRM dialer and call logging flows using Smart Embed plus Phone APIs | [phone](../phone/SKILL.md) + [zoom-oauth](../oauth/SKILL.md) + [zoom-webhooks](../webhooks/SKILL.md) |
| [Rivet Event-Driven API Orchestrator](use-cases/rivet-event-driven-api-orchestrator.md) | Build a Node.js backend that combines webhooks and API actions through Rivet module clients | [rivet-sdk](../rivet-sdk/SKILL.md) + [zoom-oauth](../oauth/SKILL.md) + [zoom-rest-api](../rest-api/SKILL.md) |
| [Probe SDK Preflight Readiness Gate](use-cases/probe-sdk-preflight-readiness-gate.md) | Add browser/device/network diagnostics and readiness policy before Meeting SDK or Video SDK joins | [probe-sdk](../probe-sdk/SKILL.md) + [zoom-meeting-sdk](../meeting-sdk/SKILL.md) or [zoom-video-sdk](../video-sdk/SKILL.md) |

## Complete Use-Case Index

- [APIs vs MCP Routing](use-cases/apis-vs-mcp-routing.md): choose API-only, MCP-only, or hybrid routing using official Zoom criteria.
- [AI Companion Integration](use-cases/ai-companion-integration.md): connect Zoom AI Companion capabilities to your app workflow.
- [AI Integration](use-cases/ai-integration.md): add summarization, transcription, or assistant logic using Zoom data surfaces.
- [Backend Automation (S2S OAuth)](use-cases/backend-automation-s2s-oauth.md): run server-side jobs with account-level OAuth credentials.
- [Collaborative Apps](use-cases/collaborative-apps.md): build shared in-meeting app state and interactions.
- [Contact Center Integration](use-cases/contact-center-integration.md): connect Zoom Contact Center signals to external systems.
- [Contact Center App Lifecycle and Context Switching](use-cases/contact-center-app-lifecycle-and-context-switching.md): implement event-driven engagement state and safe context switching in Contact Center apps.
- [Virtual Agent Campaign Web and Mobile Wrapper](use-cases/virtual-agent-campaign-web-mobile-wrapper.md): deploy campaign-based Virtual Agent chat across website and Android/iOS WebView wrappers.
- [Virtual Agent Knowledge Base Sync Pipeline](use-cases/virtual-agent-knowledge-base-sync-pipeline.md): automate knowledge-base ingestion with a web sync strategy or a custom API connector.
- [Zoom Phone Smart Embed CRM Integration](use-cases/zoom-phone-smart-embed-crm.md): integrate Smart Embed events, Phone APIs, and CRM workflows with migration-safe data handling.
- [Rivet Event-Driven API Orchestrator](use-cases/rivet-event-driven-api-orchestrator.md): build a Node.js backend that combines webhook handling and API orchestration with Rivet.
- [Probe SDK Preflight Readiness Gate](use-cases/probe-sdk-preflight-readiness-gate.md): run browser/device/network diagnostics before launching meeting or video session workflows.
- [Custom Video](use-cases/custom-video.md): decide between Video SDK and related components for custom session UX.
- [Custom Meeting UI (Web)](use-cases/custom-meeting-ui-web.md): use Meeting SDK Component View for a custom UI around a real Zoom meeting.
- [Scribe Transcription Pipeline](use-cases/scribe-transcription-pipeline.md): use AI Services Scribe for on-demand file transcription and batch archive processing.
- [Video SDK Bring Your Own Storage](use-cases/video-sdk-bring-your-own-storage.md): configure Video SDK cloud recordings to write directly to your own S3 bucket.
- [Customer Support Cobrowsing](use-cases/customer-support-cobrowsing.md): implement customer-agent collaborative browsing support flows.
- [Embed Meetings](use-cases/embed-meetings.md): embed the Zoom meeting experience in your app.
- [Form Completion Assistant](use-cases/form-completion-assistant.md): build guided flows for form filling and completion assistance.
- [HD Video Resolution](use-cases/hd-video-resolution.md): enable high-definition video and troubleshoot its requirements.
- [High-Volume Meeting Platform](use-cases/high-volume-meeting-platform.md): build distributed meeting creation and event processing with concrete fallback patterns.
- [Immersive Experiences](use-cases/immersive-experiences.md): use Zoom Apps Layers APIs for custom in-meeting visuals.
- [In-Meeting Apps](use-cases/in-meeting-apps.md): build Zoom Apps that run directly inside meeting and webinar contexts.
- [Marketplace Publishing](use-cases/marketplace-publishing.md): prepare and ship a Zoom app through Marketplace review.
- [Meeting Automation](use-cases/meeting-automation.md): create, update, and manage meetings programmatically.
- [Meeting Bots](use-cases/meeting-bots.md): build bots for meeting join, capture, and real-time analysis.
- [Native Meeting SDK Multi-Platform Delivery](use-cases/native-meeting-sdk-multi-platform.md): standardize Android, iOS, macOS, and Unreal Meeting SDK delivery with shared auth and version controls.
- [Native Video SDK Multi-Platform Delivery](use-cases/native-video-sdk-multi-platform.md): standardize Android, iOS, macOS, and Unity Video SDK delivery with shared auth and version controls.
- [Meeting Details with Events](use-cases/meeting-details-with-events.md): combine REST retrieval with webhook event streams.
- [Minutes Calculation](use-cases/minutes-calculation.md): compute usage and minute metrics across meetings/sessions.
- [Prebuilt Video UI](use-cases/prebuilt-video-ui.md): use UI Toolkit for faster Video SDK-based UI delivery.
- [QSS Monitoring](use-cases/qss-monitoring.md): monitor Zoom quality statistics and performance indicators.
- [Raw Recording](use-cases/raw-recording.md): capture raw streams for custom recording and processing pipelines.
- [Electron Meeting Embed](use-cases/electron-meeting-embed.md): embed meetings in an Electron desktop application.
- [Flutter Video Sessions](use-cases/flutter-video-sessions.md): build Video SDK sessions in Flutter mobile apps.
- [React Native Meeting Embed](use-cases/react-native-meeting-embed.md): embed Meeting SDK into React Native apps.
- [React Native Video Sessions](use-cases/react-native-video-sessions.md): build custom video sessions in React Native.
- [Real-Time Media Streams](use-cases/real-time-media-streams.md): consume live media/transcript streams via RTMS.
- [Recording Download Pipeline](use-cases/recording-download-pipeline.md): automate recording retrieval and storage pipelines.
- [Recording & Transcription](use-cases/recording-transcription.md): manage post-meeting recordings and transcript workflows.
- [Retrieve Meeting and Subscribe Events](use-cases/retrieve-meeting-and-subscribe-events.md): combine REST meeting retrieval with event subscriptions.
- [SaaS App OAuth Integration](use-cases/saas-app-oauth-integration.md): implement user-level OAuth in multi-tenant SaaS apps.
- [SDK Size Optimization](use-cases/sdk-size-optimization.md): reduce bundle/runtime footprint for SDK-based apps.
- [SDK Wrappers and GUI](use-cases/sdk-wrappers-gui.md): evaluate wrapper patterns and GUI frameworks around SDKs.
- [Team Chat LLM Bot](use-cases/team-chat-llm-bot.md): build a Team Chat bot with LLM-powered responses.
- [Testing and Development](use-cases/testing-development.md): set up local testing patterns, mocks, and safe development loops.
- [Token and Scope Troubleshooting](use-cases/token-and-scope-troubleshooting.md): debug OAuth scope and token mismatch issues.
- [Transcription Bot (Linux)](use-cases/transcription-bot-linux.md): run Linux meeting bots for live transcription workloads.
- [Usage Reporting and Analytics](use-cases/usage-reporting-analytics.md): collect and analyze usage/reporting data.
- [User and Meeting Creation](use-cases/user-and-meeting-creation.md): provision users and schedule meetings in one flow.
- [Web SDK Embedding](use-cases/web-sdk-embedding.md): embed meeting experiences in browser-based web apps.
- [Server-to-Server OAuth with Webhooks](use-cases/server-to-server-oauth-with-webhooks.md): combine account OAuth with event-driven backend processing.
- [Meeting Links vs Embedding](use-cases/meeting-links-vs-embedding.md): choose between `join_url` distribution and SDK embedding.
- [Enterprise App Deployment](use-cases/enterprise-app-deployment.md): deploy, govern, and operate Zoom integrations at enterprise scale.

## Prerequisites

1. Zoom account (Pro, Business, or Enterprise)
2. App created in [Zoom App Marketplace](https://marketplace.zoom.us/)
3. OAuth credentials (Client ID and Secret)

## References

- [Known Limitations & Quirks](references/known-limitations.md)

## Quick Start

1. Go to [marketplace.zoom.us](https://marketplace.zoom.us/)
2. Click **Develop** → **Build App**
3. Select an app type (see [references/app-types.md](references/app-types.md))
4. Configure OAuth and scopes
5. Copy credentials to your application
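
To show where the copied credentials end up, here is a minimal sketch of a token request, assuming a Server-to-Server OAuth app (which also supplies an Account ID). `buildS2sTokenRequest` and `TokenRequest` are hypothetical names; confirm the endpoint and parameters against [references/authentication.md](references/authentication.md), since other app types use different grant types.

```ts
// Hypothetical shape: a URL plus the options to pass to fetch().
interface TokenRequest {
  url: string;
  method: 'POST';
  headers: Record<string, string>;
  body: string;
}

// Hypothetical helper; assumes a Server-to-Server OAuth app.
function buildS2sTokenRequest(
  accountId: string,
  clientId: string,
  clientSecret: string,
): TokenRequest {
  const form = new URLSearchParams({
    grant_type: 'account_credentials',
    account_id: accountId,
  });
  return {
    url: 'https://zoom.us/oauth/token',
    method: 'POST',
    headers: {
      // HTTP Basic auth: base64("clientId:clientSecret").
      Authorization: `Basic ${btoa(`${clientId}:${clientSecret}`)}`,
      'Content-Type': 'application/x-www-form-urlencoded',
    },
    body: form.toString(),
  };
}
```

Send it from a server only (for example, `const { url, ...init } = buildS2sTokenRequest(...)` followed by `fetch(url, init)`) so the client secret never reaches a browser.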

## Detailed References

- **[references/authentication.md](references/authentication.md)** - OAuth 2.0, S2S OAuth, JWT patterns
- **[references/app-types.md](references/app-types.md)** - Decision guide for app types
- **[references/scopes.md](references/scopes.md)** - OAuth scopes reference
- **[references/marketplace.md](references/marketplace.md)** - Marketplace portal navigation
- **[references/query-routing-playbook.md](references/query-routing-playbook.md)** - Route complex queries to the right specialized skills
- **[references/interview-answer-routing.md](references/interview-answer-routing.md)** - Short interview-ready answer pattern for zoom-general routing
- **[references/routing-implementation.md](references/routing-implementation.md)** - Concrete TypeScript query classification and skill handoff contract
- **[references/automatic-skill-chaining-rest-webhooks.md](references/automatic-skill-chaining-rest-webhooks.md)** - Executable process for REST + webhook chained workflows
- **[references/meeting-webhooks-oauth-refresh-orchestration.md](references/meeting-webhooks-oauth-refresh-orchestration.md)** - Concrete design for meeting creation + webhook updates + OAuth token refresh
- **[references/distributed-meeting-fallback-architecture.md](references/distributed-meeting-fallback-architecture.md)** - High-volume distributed architecture with retries, circuit breakers, and reconciliation fallbacks
- **[references/community-repos.md](references/community-repos.md)** - Curated official Zoom sample repositories by product

## SDK Maintenance

- **[references/sdk-upgrade-guide.md](references/sdk-upgrade-guide.md)** - Version policy, upgrade steps
- **[references/sdk-upgrade-workflow.md](references/sdk-upgrade-workflow.md)** - Reusable version-by-version upgrade workflow based on the changelog and RSS feed
- **[references/sdk-logs-troubleshooting.md](references/sdk-logs-troubleshooting.md)** - Collecting SDK logs

## Resources

- **Official docs**: https://developers.zoom.us/
- **Marketplace**: https://marketplace.zoom.us/
- **Developer forum**: https://devforum.zoom.us/

## Environment Variables

- See [references/environment-variables.md](references/environment-variables.md) for standardized `.env` keys and where to find each value.

## Operations

- [RUNBOOK.md](RUNBOOK.md) - 5-minute preflight and debugging checklist.
