# App Types

Choose the right Zoom app type for your integration.

## Overview

Zoom Marketplace has three app types:

| App Type | Use Case |
|----------|----------|
| **General App** | Flexible - configure surfaces, embeds, OAuth, webhooks |
| **Server-to-Server OAuth** | Backend automation, no user authorization |
| **Webhook Only** | Receive events only, no API access |

## General App

The modular app type. Pick what you need:

### OAuth Type (choose one)

| Type | Scopes | Authorization |
|------|--------|---------------|
| **Admin** | Admin scopes (`*:admin`) | Entire account or specific users |
| **User** | User scopes | Only the authorizing user (self-service) |
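
The scopes you plan to request usually settle this choice. A minimal sketch, assuming the `*:admin` pattern in the table is the only signal that matters; the helper `required_oauth_type` is hypothetical and the scope strings are illustrative examples.

```python
from collections.abc import Iterable


def required_oauth_type(scopes: Iterable[str]) -> str:
    """Hypothetical helper: pick the OAuth type implied by a list of scopes."""
    # Assumption: one scope matching `*:admin` is enough to require Admin.
    if any(scope.endswith(":admin") for scope in scopes):
        return "Admin"
    return "User"


# Illustrative scope names; check them against the scopes your app lists.
print(required_oauth_type(["meeting:read", "user:read:admin"]))  # Admin
print(required_oauth_type(["meeting:read"]))  # User
```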

### Surfaces (product contexts)

Your app can interact with these Zoom products:

- Meetings
- Webinars
- Rooms
- Phone
- Team Chat
- Contact Center
- Whiteboard
- Virtual Agent
- Events
- Mail
- Workflows

### Embeds (SDKs)

Embed Zoom functionality in your app:

| Embed | Description |
|-------|-------------|
| **Meeting SDK** | Embed Zoom meetings |
| **Contact Center SDK** | Embed Contact Center |
| **Phone SDK** | Embed Phone functionality |

### Access

Configure in the Access tab:

- **Secret Token** - Verify webhook notifications
- **Event Subscription** - Webhooks
- **WebSockets** - Real-time event connections
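
A minimal sketch of verifying a notification with the Secret Token. It assumes Zoom signs `v0:{timestamp}:{raw body}` with HMAC-SHA256, sends the result as `v0={hex digest}` in an `x-zm-signature` header, and sends the timestamp in Unix seconds in `x-zm-request-timestamp`; confirm these against the webhook docs. The function name and the five-minute replay window are hypothetical.

```python
import hashlib
import hmac
import time


def verify_webhook(
    secret_token: str,
    timestamp: str,  # assumed header: x-zm-request-timestamp (Unix seconds)
    raw_body: bytes,  # exact request bytes, before JSON parsing
    signature: str,  # assumed header: x-zm-signature
    max_age_seconds: int = 300,  # hypothetical replay window
) -> bool:
    """Hypothetical helper: True if the signature matches and is recent."""
    try:
        age = abs(time.time() - int(timestamp))
    except ValueError:
        return False  # timestamp is not an integer
    if age > max_age_seconds:
        return False  # outside the allowed window, possibly a replay

    # Assumed signed message format: v0:{timestamp}:{raw body}
    message = b"v0:" + timestamp.encode() + b":" + raw_body
    digest = hmac.new(secret_token.encode(), message, hashlib.sha256).hexdigest()

    # Constant-time comparison avoids leaking the match position via timing.
    return hmac.compare_digest(f"v0={digest}".encode(), signature.encode())
```

The sketch hashes the raw bytes because re-serializing parsed JSON can change whitespace or key order and produce a different digest.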

### Scopes

Define which API methods the app can call. Scopes are:

- Restricted to specific resources
- Reviewed by Zoom during app submission
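
Because scopes gate API methods, an app can compare what it was granted with what a call needs before sending the request. A minimal sketch, assuming the token response returns granted scopes as a space-separated string (the OAuth 2.0 convention); `missing_scopes` is a hypothetical helper and the scope names are illustrative.

```python
def missing_scopes(granted: str, required: set[str]) -> set[str]:
    """Hypothetical helper: return required scopes that were not granted."""
    # Assumption: `granted` is a space-separated scope string.
    return required - set(granted.split())


# Illustrative scope names only.
granted = "meeting:read user:read"
print(sorted(missing_scopes(granted, {"meeting:read", "meeting:write"})))
# ['meeting:write']
```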

### Features in General App

A General App can also include:

- **Zoom Apps** - Apps that run inside the Zoom client

## Server-to-Server OAuth

Backend automation without user authorization.

- No user interaction required
- Access your account's data
- Can include webhooks and zoom-websockets
- Best for: automation, reporting, integrations
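
With no user in the loop, the backend exchanges the app's own credentials for an access token. A minimal sketch, assuming the token endpoint is `https://zoom.us/oauth/token`, the grant type is `account_credentials`, and the client ID and secret go in an HTTP Basic header; confirm these against the OAuth docs. Both function names are hypothetical.

```python
import base64
import json
from urllib.parse import urlencode
from urllib.request import Request, urlopen

TOKEN_URL = "https://zoom.us/oauth/token"  # assumed token endpoint


def build_token_request(account_id: str, client_id: str, client_secret: str) -> Request:
    """Hypothetical helper: build the token request without sending it."""
    # HTTP Basic credentials: base64("client_id:client_secret")
    credentials = base64.b64encode(f"{client_id}:{client_secret}".encode()).decode()
    # Assumed grant type and parameter name for Server-to-Server OAuth.
    body = urlencode({"grant_type": "account_credentials", "account_id": account_id})
    return Request(
        TOKEN_URL,
        data=body.encode(),
        headers={
            "Authorization": f"Basic {credentials}",
            "Content-Type": "application/x-www-form-urlencoded",
        },
        method="POST",
    )


def fetch_access_token(account_id: str, client_id: str, client_secret: str) -> str:
    """Hypothetical helper: send the request and return the access token."""
    request = build_token_request(account_id, client_id, client_secret)
    with urlopen(request, timeout=10) as response:
        return json.load(response)["access_token"]
```

Access tokens expire, so a long-running job would cache the token and request a new one when it lapses rather than calling this before every API request.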

## Webhook Only

Event notifications only.

- Receive events, no API calls
- No OAuth tokens needed
- Best for: event logging, triggering external workflows

Use this when you ONLY need events. Otherwise, add webhooks to a General App or a Server-to-Server OAuth (S2S) app.
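
A minimal sketch of an event handler that needs no OAuth token. It assumes Zoom validates the endpoint with an `endpoint.url_validation` event carrying `payload.plainToken` and expects `plainToken` plus an HMAC-SHA256 `encryptedToken` in reply; confirm this against the webhook docs. `handle_event` is hypothetical, and signature verification is left out here but belongs in front of it on a real endpoint.

```python
import hashlib
import hmac
import logging

logger = logging.getLogger("zoom.webhooks")  # hypothetical logger name


def handle_event(secret_token: str, body: dict) -> dict:
    """Hypothetical helper: return the JSON body to send with HTTP 200."""
    event = body.get("event")

    # Assumed handshake: prove the endpoint holds the Secret Token.
    if event == "endpoint.url_validation":
        plain_token = body["payload"]["plainToken"]
        encrypted_token = hmac.new(
            secret_token.encode(), plain_token.encode(), hashlib.sha256
        ).hexdigest()
        return {"plainToken": plain_token, "encryptedToken": encrypted_token}

    # Any other event is logged; an external workflow could be queued here.
    logger.info("received event: %s", event)
    return {}
```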

## Decision Guide

| Need | App Type |
|------|----------|
| Call APIs for your account (backend) | Server-to-Server OAuth |
| Call APIs on behalf of users | General App (Admin or User OAuth) |
| Embed Zoom meetings | General App + Meeting SDK embed |
| Embed Contact Center | General App + Contact Center SDK embed |
| Embed Phone | General App + Phone SDK embed |
| Build an in-client app | General App + Zoom Apps |
| Receive events only | Webhook Only |
| Receive events + call APIs | General App or S2S (with webhooks) |
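
The table can be read as an ordered set of checks, which helps when an integration has several needs at once. A minimal sketch, assuming any embed, in-client, or on-behalf-of-users need takes priority and selects a General App; `choose_app_type` and the need labels are hypothetical.

```python
# Hypothetical need labels mapped to the General App features in the table.
GENERAL_APP_FEATURES = {
    "meeting_embed": "Meeting SDK embed",
    "contact_center_embed": "Contact Center SDK embed",
    "phone_embed": "Phone SDK embed",
    "in_client": "Zoom Apps",
}


def choose_app_type(needs: set[str]) -> str:
    """Hypothetical helper: map a set of needs to an app type."""
    features = [label for need, label in GENERAL_APP_FEATURES.items() if need in needs]

    # Assumption: General App needs take priority over backend-only access.
    if features or "user_api" in needs:
        app = " + ".join(["General App", *features])
    elif "account_api" in needs:
        app = "Server-to-Server OAuth"
    elif "events" in needs:
        return "Webhook Only"  # events are the only recognized need
    else:
        raise ValueError("no recognized need")

    # Events combined with any other need become webhooks on the chosen app.
    return f"{app} (with webhooks)" if "events" in needs else app


print(choose_app_type({"events"}))  # Webhook Only
print(choose_app_type({"account_api", "events"}))  # Server-to-Server OAuth (with webhooks)
print(choose_app_type({"meeting_embed"}))  # General App + Meeting SDK embed
```

The last table row resolves on whose data the API calls touch: your own account points to Server-to-Server OAuth, calls on behalf of users point to a General App.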

## Resources

- **App types docs**: https://developers.zoom.us/docs/integrations/
- **Marketplace**: https://marketplace.zoom.us/
