# Authentication

Authentication methods for Zoom APIs and SDKs.

## Overview

Zoom supports multiple authentication methods depending on your use case:

| Method | Use Case |
|--------|----------|
| **OAuth 2.0** | User-authorized access (on behalf of user) |
| **Server-to-Server OAuth** | Server-side automation (no user interaction) |
| **SDK JWT** | Meeting SDK and Video SDK authentication |

## OAuth 2.0

For apps that act on behalf of users.

### Flow

```
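1. User clicks "Connect with Zoom" in your app
2. Your app redirects the user to the Zoom authorization URL
3. User grants permission
4. Zoom redirects back to your redirect URI with an authorization code
5. Your server exchanges the code for an access token
6. Your app calls Zoom APIs with the access token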
```
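
Step 4 can be sketched as follows, assuming the authorization code arrives in a `code` query parameter, as in the standard OAuth 2.0 authorization code flow. The `query_param` helper, the callback URL, and the code value are hypothetical.

```bash
# Hypothetical helper: print the raw (still percent-encoded) value of a query parameter.
# Usage: query_param URL NAME
query_param() {
  # Drop everything up to the first "?", put one key=value pair per line, keep NAME.
  printf '%s\n' "${1#*[?]}" | tr '&' '\n' | sed -n "s/^$2=//p"
}

# Hypothetical callback URL; assumes the standard OAuth 2.0 "code" parameter.
CALLBACK_URL="https://example.com/zoom/callback?code=sample-auth-code"

AUTH_CODE=$(query_param "$CALLBACK_URL" code)
printf '%s\n' "$AUTH_CODE"  # prints: sample-auth-code
```

In a real app, your web framework's query parser should do this work and also decode the value.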

### Authorization URL

```
https://zoom.us/oauth/authorize?response_type=code&client_id={clientId}&redirect_uri={redirectUri}
```
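
The redirect URI is itself a URL, so it needs percent-encoding before it goes into the query string. A minimal sketch, assuming ASCII input; the `urlencode` helper, client ID, and redirect URI are hypothetical.

```bash
# Hypothetical helper: percent-encode everything except RFC 3986 unreserved characters.
# Assumes ASCII input.
urlencode() {
  s=$1
  while [ -n "$s" ]; do
    rest=${s#?}        # everything after the first character
    c=${s%"$rest"}     # the first character
    case $c in
      [A-Za-z0-9._~-]) printf '%s' "$c" ;;
      *) printf '%%%02X' "'$c" ;;  # a leading quote makes printf use the character code
    esac
    s=$rest
  done
}

# Hypothetical values; substitute your app's own.
CLIENT_ID="sample-client-id"
REDIRECT_URI="https://example.com/zoom/callback"

AUTH_URL="https://zoom.us/oauth/authorize?response_type=code&client_id=$(urlencode "$CLIENT_ID")&redirect_uri=$(urlencode "$REDIRECT_URI")"
printf '%s\n' "$AUTH_URL"
```

Without encoding, a `?` or `&` inside the redirect URI would be read as part of the authorization URL's own query string.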

### Token Exchange

```bash
curl -X POST "https://zoom.us/oauth/token" \
  -H "Authorization: Basic {base64(clientId:clientSecret)}" \
  -d "grant_type=authorization_code&code={authCode}&redirect_uri={redirectUri}"
```
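
The Basic credential on this request is the Base64 encoding of `clientId:clientSecret`. If you need to build the header yourself, one way is sketched here; the `basic_header` helper and the credentials are hypothetical.

```bash
# Hypothetical helper: build the HTTP Basic Authorization header.
# Usage: basic_header CLIENT_ID CLIENT_SECRET
basic_header() {
  # printf adds no trailing newline to the credentials;
  # tr removes the line breaks that base64 may add to its output.
  encoded=$(printf '%s:%s' "$1" "$2" | base64 | tr -d '\n')
  printf 'Authorization: Basic %s\n' "$encoded"
}

# Hypothetical credentials.
basic_header "id" "secret"  # prints: Authorization: Basic aWQ6c2VjcmV0
```

Using `echo` instead of `printf` would encode a trailing newline as part of the secret, producing a different credential.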

## Server-to-Server OAuth

For server-side automation without user interaction.

### Get Access Token

```bash
curl -X POST "https://zoom.us/oauth/token?grant_type=account_credentials&account_id={accountId}" \
  -H "Authorization: Basic {base64(clientId:clientSecret)}"
```

### Response

```json
{
  "access_token": "eyJ...",
  "token_type": "bearer",
  "expires_in": 3600
}
```
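
`expires_in` is in seconds, so this token lasts one hour. The sketch below reads the response and decides when to request a new token. The sample token, the 60-second safety margin, and the `needs_new_token` helper are assumptions, and the `sed` patterns assume a flat, single-line JSON object.

```bash
# Hypothetical single-line response with the same fields as the sample.
RESPONSE='{"access_token": "sample-token", "token_type": "bearer", "expires_in": 3600}'

# Extract the two fields; assumes flat JSON with no escaped quotes.
ACCESS_TOKEN=$(printf '%s\n' "$RESPONSE" | sed -n 's/.*"access_token": *"\([^"]*\)".*/\1/p')
EXPIRES_IN=$(printf '%s\n' "$RESPONSE" | sed -n 's/.*"expires_in": *\([0-9][0-9]*\).*/\1/p')

MARGIN=60                  # assumed safety margin, in seconds
RECEIVED_AT=$(date +%s)    # when the response arrived, as a Unix timestamp
RENEW_AT=$((RECEIVED_AT + EXPIRES_IN - MARGIN))

# Hypothetical helper: succeeds once the given Unix time reaches the renewal point.
needs_new_token() {
  [ "$1" -ge "$RENEW_AT" ]
}

if needs_new_token "$(date +%s)"; then
  echo "Request a new access token"
else
  echo "Authorization: Bearer $ACCESS_TOKEN"
fi
```

Reusing the token until shortly before it expires avoids a token request on every API call. For production code, prefer a real JSON parser such as `jq`.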

## SDK JWT Signatures

For Meeting SDK and Video SDK authentication. See:
- [Meeting SDK Authorization](../../meeting-sdk/references/authorization.md)
- [Video SDK Authorization](../../video-sdk/references/authorization.md)

### Best Practices

| Practice | Recommendation |
|----------|----------------|
| **Expiry (`exp`)** | Set to ~10 seconds after generation so the signature is short-lived |
| **Issued At (`iat`)** | If `exp - iat >= 2 hours` is required, backdate by 2 hours so a short `exp` still meets that minimum |
| **Generate server-side** | Never expose secrets in client code |
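
The two timing rows can be sketched as follows, assuming the `exp - iat >= 2 hours` rule applies. The `timing_claims` helper is hypothetical and covers only `iat` and `exp`; the remaining claims and the signing step are SDK-specific.

```bash
LIFETIME=10      # exp: ~10 seconds after generation
MIN_SPAN=7200    # assumed requirement: exp - iat >= 2 hours

# Hypothetical helper: print the iat/exp claims for a given Unix time.
timing_claims() {
  iat=$(($1 - MIN_SPAN))   # backdated by 2 hours
  exp=$(($1 + LIFETIME))
  printf '{"iat":%d,"exp":%d}\n' "$iat" "$exp"
}

timing_claims 1700000000    # prints: {"iat":1699992800,"exp":1700000010}
timing_claims "$(date +%s)" # claims for the current time
```

Here `exp - iat` is 7210 seconds, which meets the 2-hour minimum while the signature expires 10 seconds after it is generated.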

## Resources

- **OAuth docs**: https://developers.zoom.us/docs/integrations/oauth/
- **S2S OAuth docs**: https://developers.zoom.us/docs/internal-apps/s2s-oauth/
