# Authorization Patterns

Permission validation middleware and role-based access control for Zoom API integrations.

> **Note**: These are **implementation patterns for YOUR application** when building Zoom integrations. They are not Zoom's internal authorization mechanisms; they are examples of how to structure authorization logic in your own backend.

## Overview

When you chain multiple Zoom API calls, each step may require different scopes and permissions. This document provides patterns for validating authorization at each step before proceeding to the next.

## Authorization Flow

```
┌─────────────────────────────────────────────────────────────────────────┐
│                     AUTHORIZATION VALIDATION FLOW                        │
└─────────────────────────────────────────────────────────────────────────┘

┌─────────────────────────────────────────────────────────────────────────┐
│ 1. Check Token Validity                                                 │
│    └── Is token expired? → Refresh or re-authenticate                  │
│    └── Is token revoked? → Re-authenticate                             │
└─────────────────────────────────────────────────────────────────────────┘
                                    │
                                    ▼
┌─────────────────────────────────────────────────────────────────────────┐
│ 2. Validate Required Scopes                                             │
│    └── Does token have scopes for this operation?                       │
│    └── If missing → Return 403 with required scopes                     │
└─────────────────────────────────────────────────────────────────────────┘
                                    │
                                    ▼
┌─────────────────────────────────────────────────────────────────────────┐
│ 3. Check Resource Permissions                                           │
│    └── Does user have access to this resource?                          │
│    └── Is user admin/owner/member?                                      │
└─────────────────────────────────────────────────────────────────────────┘
                                    │
                                    ▼
┌─────────────────────────────────────────────────────────────────────────┐
│ 4. Execute Operation                                                    │
│    └── Call Zoom API                                                    │
│    └── Handle API-level authorization errors                            │
└─────────────────────────────────────────────────────────────────────────┘
```
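
Step 1 of this flow (refresh or re-authenticate) can be sketched as follows. This is a minimal sketch under a few assumptions: `ensureValidToken`, `ReauthenticationRequired`, the injected `refreshFn`, and the 60-second margin are hypothetical.

```javascript
// Assumption: refresh one minute early to absorb clock skew and latency
const REFRESH_MARGIN_MS = 60 * 1000;

// Hypothetical error type: the caller must start a new OAuth flow
class ReauthenticationRequired extends Error {}

/**
 * Return a usable token record, refreshing it when it is close to expiry.
 * @param {object} record - { accessToken, refreshToken, scope, expiresAt }
 * @param {Function} refreshFn - Hypothetical: exchanges a refresh token and
 *   resolves with the token endpoint's JSON response
 * @param {number} now - Current time in milliseconds
 */
async function ensureValidToken(record, refreshFn, now = Date.now()) {
  // Still comfortably valid: use it as-is
  if (record.expiresAt - now > REFRESH_MARGIN_MS) return record;

  if (!record.refreshToken) {
    throw new ReauthenticationRequired('Token expired and no refresh token is stored');
  }

  // Errors from refreshFn are left to the caller
  const data = await refreshFn(record.refreshToken);

  return {
    accessToken: data.access_token,
    // Prefer values from the response, falling back to the stored ones
    refreshToken: data.refresh_token ?? record.refreshToken,
    scope: data.scope ?? record.scope,
    expiresAt: now + data.expires_in * 1000
  };
}
```

The caller should persist the returned record whenever it differs from the input, so that a newly issued refresh token is not lost.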

## Scope Validation Middleware

### Express.js Middleware

```javascript
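const axios = require('axios');

// Assumption: app credentials are supplied through environment variables
const { CLIENT_ID, CLIENT_SECRET, REDIRECT_URI } = process.env;

// saveTokenToDatabase, getMeeting, and createMeeting are placeholders
// for helpers your application provides.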

/**
 * Middleware to validate OAuth token has required scopes
 * @param {string[]} requiredScopes - Scopes required for this route
 */
function requireScopes(requiredScopes) {
  return async (req, res, next) => {
    const token = req.headers.authorization?.replace('Bearer ', '');
    
    if (!token) {
      return res.status(401).json({
        error: 'unauthorized',
        message: 'No access token provided'
      });
    }
    
    try {
      // Get token info to check scopes
      const tokenInfo = await getTokenInfo(token);
      
      // Check if token has all required scopes
      const tokenScopes = tokenInfo.scope.split(' ');
      const missingScopes = requiredScopes.filter(
        scope => !tokenScopes.includes(scope)
      );
      
      if (missingScopes.length > 0) {
        return res.status(403).json({
          error: 'insufficient_scope',
          message: 'Token missing required scopes',
          required_scopes: requiredScopes,
          missing_scopes: missingScopes,
          your_scopes: tokenScopes
        });
      }
      
      // Attach token info to request for downstream use
      req.zoomToken = tokenInfo;
      req.zoomScopes = tokenScopes;
      next();
      
    } catch (error) {
      if (error.response?.status === 401) {
        return res.status(401).json({
          error: 'invalid_token',
          message: 'Token is invalid or expired'
        });
      }
      next(error);
    }
  };
}

/**
 * Get token information including scopes
 * 
 * IMPORTANT: Scopes are returned during OAuth token exchange, not from API calls.
 * You should store the scopes when you receive the access token.
 */
async function getTokenInfo(accessToken) {
  // For Server-to-Server OAuth: Decode JWT to get scopes
  const parts = accessToken.split('.');
  if (parts.length === 3) {
    const payload = JSON.parse(Buffer.from(parts[1], 'base64').toString());
    return {
      scope: payload.scope || '',
      exp: payload.exp,
      aud: payload.aud
    };
  }
  
  // For User OAuth tokens: Scopes are NOT available from API responses.
  // You must store scopes when you receive them during token exchange.
  // 
  // During OAuth token exchange, the response includes:
  // {
  //   "access_token": "...",
  //   "token_type": "bearer",
  //   "scope": "user:read meeting:write ...",  <-- Store this!
  //   "expires_in": 3600
  // }
  //
  // Store the scope in your database alongside the token.
  
  throw new Error(
    'User OAuth token scopes must be stored during token exchange. ' +
    'Cannot retrieve scopes from an opaque access token.'
  );
}

/**
 * Example: Store scopes during OAuth token exchange
 */
async function handleOAuthCallback(code) {
  const response = await axios.post('https://zoom.us/oauth/token', null, {
    params: {
      grant_type: 'authorization_code',
      code: code,
      redirect_uri: REDIRECT_URI
    },
    auth: {
      username: CLIENT_ID,
      password: CLIENT_SECRET
    }
  });
  
  const { access_token, refresh_token, scope, expires_in } = response.data;
  
  // IMPORTANT: Store the scope along with the token
  await saveTokenToDatabase({
    accessToken: access_token,
    refreshToken: refresh_token,
    scope: scope,  // <-- Store this for later permission checks
    expiresAt: Date.now() + (expires_in * 1000)
  });
  
  return { access_token, scope };
}

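// Usage
const express = require('express');
const app = express();
app.use(express.json()); // Required so req.body is populated for JSON requests

// Express 5 forwards rejected async handlers to error middleware;
// on Express 4, wrap each handler body in try/catch and call next(error).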

// Route requiring meeting:read scope
app.get('/api/meetings/:id',
  requireScopes(['meeting:read']),
  async (req, res) => {
    // Token already validated, proceed with API call
    const meeting = await getMeeting(req.params.id, req.headers.authorization);
    res.json(meeting);
  }
);

// Route requiring multiple scopes
app.post('/api/users/:id/meetings',
  requireScopes(['user:read', 'meeting:write']),
  async (req, res) => {
    const meeting = await createMeeting(req.params.id, req.body, req.headers.authorization);
    res.json(meeting);
  }
);
```
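
Because scopes must be stored at token exchange, the middleware needs a store it can query by access token. The following is a minimal in-memory sketch of `saveTokenToDatabase`; the `Map`, the `tokenKey` helper, and the `findTokenInDatabase` lookup are hypothetical stand-ins for a real database layer.

```javascript
const crypto = require('crypto');

// Hypothetical in-memory stand-in for a database table
const tokenStore = new Map();

// Key records by a SHA-256 hash so the raw access token is not stored
function tokenKey(accessToken) {
  return crypto.createHash('sha256').update(accessToken).digest('hex');
}

// Accepts the same fields handleOAuthCallback passes in
async function saveTokenToDatabase({ accessToken, refreshToken, scope, expiresAt }) {
  tokenStore.set(tokenKey(accessToken), { refreshToken, scope, expiresAt });
}

// Hypothetical lookup: resolves with the record, or null if the token is unknown
async function findTokenInDatabase(accessToken) {
  return tokenStore.get(tokenKey(accessToken)) ?? null;
}
```

A lookup by hash only matches tokens your app actually received, so a forged token resolves to `null`. The refresh token must remain recoverable, so a real store should encrypt it rather than hash it.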

### Scope Requirements by Operation

| Operation | User Scope | Admin Scope (S2S) |
|-----------|------------|-------------------|
| Get own user info | `user:read` | `user:read:admin` |
| List all users | N/A | `user:read:admin` |
| Create user | N/A | `user:write:admin` |
| Get own meetings | `meeting:read` | `meeting:read:admin` |
| Get any user's meetings | N/A | `meeting:read:admin` |
| Create meeting for self | `meeting:write` | `meeting:write:admin` |
| Create meeting for others | N/A | `meeting:write:admin` |
| List own recordings | `recording:read` | `recording:read:admin` |
| List any user's recordings | N/A | `recording:read:admin` |
| Delete own recording | `recording:write` | `recording:write:admin` |
| Delete any recording | N/A | `recording:write:admin` |
| Access own phone | `phone:read` | `phone:read:admin` |
| Access any user's phone | N/A | `phone:read:admin` |
| Manage phone settings | `phone:write` | `phone:write:admin` |

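> **Note**: "N/A" means the operation requires admin-level scopes and cannot be performed with user-level OAuth. The table uses Zoom's classic scope names; apps configured with granular scopes use different names.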
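
The table can be encoded as data so that either column satisfies an operation. This is a minimal sketch covering four rows; the operation keys and the `canPerform` helper are hypothetical names.

```javascript
// Hypothetical keys for four rows of the table; null represents "N/A"
const OPERATION_SCOPES = new Map([
  ['listAllUsers', { user: null, admin: 'user:read:admin' }],
  ['getOwnMeetings', { user: 'meeting:read', admin: 'meeting:read:admin' }],
  ['createMeetingForSelf', { user: 'meeting:write', admin: 'meeting:write:admin' }],
  ['createMeetingForOthers', { user: null, admin: 'meeting:write:admin' }]
]);

/**
 * Check whether a token's scopes allow an operation.
 * Unknown operations are denied.
 */
function canPerform(operation, tokenScopes) {
  const entry = OPERATION_SCOPES.get(operation);
  if (!entry) return false;

  // The admin scope always qualifies; the user scope only when one exists
  if (tokenScopes.includes(entry.admin)) return true;
  return entry.user !== null && tokenScopes.includes(entry.user);
}
```

This differs from `requireScopes`, which matches exactly: a route guarded by `['meeting:read']` rejects a token that holds only `meeting:read:admin`.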

## Role-Based Access Control

### Define Roles

```javascript
/**
 * Role definitions with allowed scopes
 */
const ROLES = {
  admin: {
    scopes: [
      'user:read:admin', 'user:write:admin',
      'meeting:read:admin', 'meeting:write:admin',
      'recording:read:admin', 'recording:write:admin',
      'account:read:admin', 'account:write:admin'
    ],
    description: 'Full administrative access'
  },
  
  manager: {
    scopes: [
      'user:read:admin',
      'meeting:read:admin', 'meeting:write:admin',
      'recording:read:admin'
    ],
    description: 'Manage meetings and view users'
  },
  
  user: {
    scopes: [
      'user:read',
      'meeting:read', 'meeting:write',
      'recording:read'
    ],
    description: 'Manage own meetings and recordings'
  },
  
  viewer: {
    scopes: [
      'meeting:read',
      'recording:read'
    ],
    description: 'View-only access'
  }
};

/**
 * Check if user role has required scope
 */
function roleHasScope(role, requiredScope) {
  const roleConfig = ROLES[role];
  if (!roleConfig) return false;
  
  return roleConfig.scopes.some(scope => {
    // Exact match
    if (scope === requiredScope) return true;
    
    // Admin scope covers non-admin version
    // e.g., meeting:read:admin covers meeting:read
    if (scope.endsWith(':admin')) {
      const baseScope = scope.replace(':admin', '');
      if (baseScope === requiredScope) return true;
    }
    
    return false;
  });
}

/**
 * Middleware to require one of the allowed roles
 */
function requireRole(allowedRoles) {
  return (req, res, next) => {
    const userRole = req.user?.role; // From your auth system
    
    if (!userRole || !allowedRoles.includes(userRole)) {
      return res.status(403).json({
        error: 'forbidden',
        message: 'Insufficient role permissions',
        required_roles: allowedRoles,
        your_role: userRole || 'none'
      });
    }
    
    next();
  };
}

// Usage
app.delete('/api/users/:id',
  requireRole(['admin']),
  requireScopes(['user:write:admin']),
  async (req, res) => {
    // Only admins can delete users
    await deleteUser(req.params.id);
    res.json({ success: true });
  }
);
```
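
Roles alone do not answer step 3 of the authorization flow (does this user have access to this resource?). A minimal sketch of an ownership check follows. It compares the meeting's `host_id` with a hypothetical `zoomUserId` field on your user object; `canAccessMeeting`, `requireMeetingAccess`, and `loadMeeting` are hypothetical, and `hasScope` is expected to behave like `roleHasScope`.

```javascript
/**
 * Admin-scoped roles may access any meeting; other roles only their own.
 * @param {string} action - 'read' or 'write'
 * @param {Function} hasScope - (role, scope) => boolean, e.g. roleHasScope
 */
function canAccessMeeting(user, meeting, action, hasScope) {
  if (hasScope(user.role, `meeting:${action}:admin`)) return true;

  // zoomUserId is a hypothetical field linking your user to a Zoom user
  const isOwner = Boolean(user.zoomUserId) && meeting.host_id === user.zoomUserId;
  return isOwner && hasScope(user.role, `meeting:${action}`);
}

/**
 * Hypothetical middleware: load the meeting, then enforce the check.
 * @param {Function} loadMeeting - (req) => Promise resolving with the meeting
 */
function requireMeetingAccess(action, loadMeeting, hasScope) {
  return async (req, res, next) => {
    let meeting;
    try {
      meeting = await loadMeeting(req);
    } catch (error) {
      return next(error);
    }

    if (!req.user || !canAccessMeeting(req.user, meeting, action, hasScope)) {
      return res.status(403).json({
        error: 'forbidden',
        message: 'No access to this meeting'
      });
    }

    req.meeting = meeting; // Avoid a second fetch in the route handler
    next();
  };
}
```

This check matters most when your backend calls Zoom with an admin-scoped token, because Zoom then authorizes the token rather than your end user.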

## Permission Checking Between Chained Operations

### Chain Validation Pattern

```javascript
/**
 * Validate permissions for a multi-step operation
 * before executing any steps
 */
async function validateChainPermissions(operations, tokenScopes) {
  const allRequiredScopes = new Set();
  
  for (const op of operations) {
    for (const scope of op.requiredScopes) {
      allRequiredScopes.add(scope);
    }
  }
  
  const missingScopes = [...allRequiredScopes].filter(
    scope => !tokenScopes.includes(scope)
  );
  
  if (missingScopes.length > 0) {
    return {
      valid: false,
      missingScopes,
      message: `Cannot complete operation chain. Missing scopes: ${missingScopes.join(', ')}`
    };
  }
  
  return { valid: true };
}

/**
 * Execute a chain of operations with permission validation
 */
async function executeAuthorizedChain(operations, accessToken) {
  // Get token scopes
  const tokenInfo = await getTokenInfo(accessToken);
  const tokenScopes = tokenInfo.scope.split(' ');
  
  // Validate all permissions upfront
  const validation = await validateChainPermissions(operations, tokenScopes);
  if (!validation.valid) {
    throw new Error(validation.message);
  }
  
  // Execute operations in sequence
  const results = [];
  for (const op of operations) {
    console.log(`Executing: ${op.name}`);
    
    try {
      const result = await op.execute(accessToken, results);
      results.push({ name: op.name, success: true, data: result });
    } catch (error) {
      // Check if it's an authorization error
      if (error.response?.status === 403) {
        throw new Error(`Authorization failed at step "${op.name}": ${error.response.data.message}`);
      }
      throw error;
    }
  }
  
  return results;
}

// Example: User + Meeting creation chain
const userMeetingChain = [
  {
    name: 'createUser',
    requiredScopes: ['user:write:admin'],
    execute: async (token, previousResults) => {
      return await createUser({
        email: 'new@example.com',
        firstName: 'New',
        lastName: 'User'
      }, token);
    }
  },
  {
    name: 'createMeeting',
    requiredScopes: ['meeting:write:admin'],
    execute: async (token, previousResults) => {
      const user = previousResults.find(r => r.name === 'createUser').data;
      return await createMeeting(user.id, {
        topic: 'Onboarding Meeting'
      }, token);
    }
  }
];

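// Usage (wrapped in a function: top-level await is not valid in CommonJS)
async function runUserMeetingChain(accessToken) {
  try {
    const results = await executeAuthorizedChain(userMeetingChain, accessToken);
    console.log('Chain completed:', results);
  } catch (error) {
    console.error('Chain failed:', error.message);
  }
}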
```

## Graceful Degradation

### Handle Partial Permissions

```javascript
/**
 * Execute with graceful degradation when permissions are partial
 */
async function executeWithDegradation(operations, accessToken) {
  const tokenInfo = await getTokenInfo(accessToken);
  const tokenScopes = tokenInfo.scope.split(' ');
  
  const results = [];
  
  for (const op of operations) {
    // Check if we have permission for this operation
    const hasPermission = op.requiredScopes.every(
      scope => tokenScopes.includes(scope)
    );
    
    if (!hasPermission) {
      if (op.required) {
        // Required operation - fail the chain
        throw new Error(`Missing required scopes for ${op.name}: ${op.requiredScopes.join(', ')}`);
      } else {
        // Optional operation - skip with warning
        console.warn(`Skipping ${op.name}: insufficient permissions`);
        results.push({
          name: op.name,
          skipped: true,
          reason: 'insufficient_permissions',
          required_scopes: op.requiredScopes
        });
        continue;
      }
    }
    
    // Execute operation
    const result = await op.execute(accessToken, results);
    results.push({ name: op.name, success: true, data: result });
  }
  
  return results;
}

// Example with optional operations
const meetingWithOptionalRecording = [
  {
    name: 'getMeeting',
    required: true,
    requiredScopes: ['meeting:read'],
    execute: async (token) => getMeetingDetails(meetingId, token)
  },
  {
    name: 'getRecordings',
    required: false, // Optional - won't fail chain
    requiredScopes: ['recording:read'],
    execute: async (token, prev) => {
      const meeting = prev.find(r => r.name === 'getMeeting').data;
      return getRecordings(meeting.uuid, token);
    }
  }
];
```

## Authorization Decision Flowchart

```
┌──────────────────────────────────────────────────────────────────────────┐
│                      AUTHORIZATION DECISION FLOW                          │
└──────────────────────────────────────────────────────────────────────────┘

                        ┌─────────────────┐
                        │ Receive Request │
                        └────────┬────────┘
                                 │
                                 ▼
                    ┌────────────────────────┐
                    │  Is token present?     │
                    └───────────┬────────────┘
                                │
                    ┌───────────┴───────────┐
                    │ NO                    │ YES
                    ▼                       ▼
            ┌───────────────┐     ┌────────────────────┐
            │ Return 401    │     │ Is token valid?    │
            │ Unauthorized  │     └─────────┬──────────┘
            └───────────────┘               │
                                ┌───────────┴───────────┐
                                │ NO                    │ YES
                                ▼                       ▼
                        ┌───────────────┐     ┌────────────────────┐
                        │ Return 401    │     │ Has required       │
                        │ Invalid Token │     │ scopes?            │
                        └───────────────┘     └─────────┬──────────┘
                                                        │
                                            ┌───────────┴───────────┐
                                            │ NO                    │ YES
                                            ▼                       ▼
                                    ┌───────────────┐     ┌────────────────────┐
                                    │ Return 403    │     │ Has resource       │
                                    │ Insufficient  │     │ access?            │
                                    │ Scope         │     └─────────┬──────────┘
                                    └───────────────┘               │
                                                        ┌───────────┴───────────┐
                                                        │ NO                    │ YES
                                                        ▼                       ▼
                                                ┌───────────────┐     ┌────────────────┐
                                                │ Return 403    │     │ Execute        │
                                                │ Forbidden     │     │ Operation      │
                                                └───────────────┘     └────────────────┘
```
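
The flowchart maps to a pure function, which makes the order of the checks easy to unit test. This is a minimal sketch: `decideAuthorization` and its input fields are hypothetical, and "valid" is assumed to mean that a stored record exists and has not expired.

```javascript
/**
 * Hypothetical encoding of the decision flow; checks run in flowchart order.
 * @param {object} input
 * @param {string} [input.token] - Bearer token from the request
 * @param {object} [input.record] - Stored { scope, expiresAt } for the token
 * @param {string[]} input.requiredScopes - Scopes the operation needs
 * @param {boolean} input.hasResourceAccess - Result of your resource check
 * @param {number} now - Current time in milliseconds
 */
function decideAuthorization(input, now = Date.now()) {
  const { token, record, requiredScopes, hasResourceAccess } = input;

  // Is token present?
  if (!token) {
    return { allow: false, status: 401, error: 'unauthorized' };
  }

  // Is token valid? (assumption: known to the app and not expired)
  if (!record || record.expiresAt <= now) {
    return { allow: false, status: 401, error: 'invalid_token' };
  }

  // Has required scopes?
  const granted = record.scope.split(' ');
  const missingScopes = requiredScopes.filter(scope => !granted.includes(scope));
  if (missingScopes.length > 0) {
    return { allow: false, status: 403, error: 'insufficient_scope', missingScopes };
  }

  // Has resource access?
  if (!hasResourceAccess) {
    return { allow: false, status: 403, error: 'forbidden' };
  }

  return { allow: true };
}
```

Running the 401 checks first means an unauthenticated caller learns nothing about required scopes or resource access.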

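## Common Authorization Errors

These are application-level error codes for your backend to return. Zoom's own API responses use numeric error codes, documented in the API Error Codes reference under Resources.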

| Status | Error | Cause | Solution |
|--------|-------|-------|----------|
| 401 | `invalid_token` | Token expired or revoked | Refresh token or re-authenticate |
| 401 | `unauthorized` | No token provided | Include Authorization header |
| 403 | `insufficient_scope` | Token missing required scope | Add the scope to the app and obtain a new token |
| 403 | `forbidden` | User lacks resource access | Check user permissions |
| 403 | `access_denied` | Admin-only operation | Use admin account |
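
Of these errors, only `invalid_token` can usually be resolved automatically; the others need a request, configuration, or permission change. A minimal client-side sketch follows, assuming axios-style errors (`error.response.status` and `error.response.data`); `callWithTokenRetry`, `call`, and `refreshAccessToken` are hypothetical names.

```javascript
/**
 * Hypothetical wrapper: retry once with a fresh token on invalid_token.
 * @param {Function} call - (accessToken) => Promise for the request
 * @param {string} accessToken - Token to try first
 * @param {Function} refreshAccessToken - () => Promise for a new token
 */
async function callWithTokenRetry(call, accessToken, refreshAccessToken) {
  try {
    return await call(accessToken);
  } catch (error) {
    // Assumption: errors carry an axios-style response object
    const { status, data } = error.response ?? {};

    // Anything other than invalid_token will not be fixed by a refresh
    if (status !== 401 || data?.error !== 'invalid_token') throw error;

    // A second failure propagates, so there is no retry loop
    const freshToken = await refreshAccessToken();
    return call(freshToken);
  }
}
```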

## Best Practices

1. **Validate upfront** - Check all permissions before starting a chain
2. **Fail fast** - Return clear error messages with required scopes
3. **Graceful degradation** - Skip optional steps rather than fail entirely
4. **Audit logging** - Log all authorization decisions
5. **Principle of least privilege** - Request only needed scopes
6. **Token caching** - Cache token info, never past the token's expiry, to avoid repeated validation calls
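
Audit logging and token caching (practices 4 and 6) can be sketched as below. `createCachedLookup`, `auditDecision`, the 60-second TTL, and the log fields are assumptions, and the injected `lookup` is assumed to resolve with an object that has `expiresAt` in milliseconds.

```javascript
/**
 * Hypothetical cache around a token lookup.
 * An entry lives for ttlMs or until the token expires, whichever is sooner.
 */
function createCachedLookup(lookup, ttlMs = 60 * 1000, clock = Date.now) {
  const cache = new Map();

  return async function cachedLookup(accessToken) {
    const now = clock();
    const hit = cache.get(accessToken);
    if (hit && hit.validUntil > now) return hit.info;

    // Drop the stale entry first so a failed lookup leaves nothing cached
    cache.delete(accessToken);
    const info = await lookup(accessToken);
    cache.set(accessToken, {
      info,
      validUntil: Math.min(now + ttlMs, info.expiresAt)
    });
    return info;
  };
}

/**
 * Hypothetical audit logger: one JSON line per decision.
 * Only the listed fields are written, so tokens never reach the log.
 */
function auditDecision(decision, write = console.log, clock = Date.now) {
  const { userId, operation, allowed, missingScopes = [] } = decision;
  write(JSON.stringify({
    at: new Date(clock()).toISOString(),
    userId,
    operation,
    allowed,
    missingScopes
  }));
}
```

The TTL bounds how long a revoked token can still be served from the cache, so keep it short. This `Map` has no size limit; a long-running service would need eviction.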

## Real-World Examples

See these use cases for authorization patterns in action:

- **[User + Meeting Creation](../use-cases/user-and-meeting-creation.md)** - Multi-step provisioning with scope validation
- **[Meeting Details with Events](../use-cases/meeting-details-with-events.md)** - REST API + webhooks with permission checking
- **[Meeting Automation](../use-cases/meeting-automation.md)** - Meeting management with admin scope requirements

## Resources

- **OAuth Scopes Reference**: https://developers.zoom.us/docs/integrations/oauth-scopes/
- **API Error Codes**: https://developers.zoom.us/docs/api/rest/error-handling/
- **Authentication Guide**: [authentication.md](authentication.md)
- **Scopes Reference**: [scopes.md](scopes.md)
