# Automatic Skill Chaining: REST API + Webhooks

This guide provides executable patterns for workflows that need both:
- synchronous REST API operations, such as creating or updating meetings (`zoom-rest-api`)
- asynchronous event processing, such as tracking meeting start, end, and participant changes (`zoom-webhooks`)

## Chain Selection Logic

```ts
export type SkillChain = {
  selectedSkills: string[];
  executionOrder: string[];
};

export function chooseRestWebhookChain(query: string): SkillChain {
  const q = query.toLowerCase();
  const needsRest = /create meeting|update meeting|list users|rest api|\/v2\//.test(q);
  const needsWebhook = /webhook|event|meeting\.started|participant|real-time update/.test(q);

  const selectedSkills = ['zoom-general'];
  if (needsRest || needsWebhook) selectedSkills.push('zoom-oauth');
  if (needsRest) selectedSkills.push('zoom-rest-api');
  if (needsWebhook) selectedSkills.push('zoom-webhooks');

  return {
    selectedSkills,
    executionOrder: selectedSkills,
  };
}
```
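
The selector only decides which skills run and in what order. A minimal sketch of consuming `executionOrder`, assuming each skill can be modeled as an async step that reads and extends a shared context; `runChain`, the `handlers` map, and the context fields are hypothetical:

```js
// Hypothetical runner: executes one handler per skill, in order.
async function runChain(chain, handlers, initialContext = {}) {
  // Fail before running anything if a selected skill has no handler.
  const missing = chain.executionOrder.filter((skill) => !handlers[skill]);
  if (missing.length > 0) throw new Error(`missing_handlers:${missing.join(',')}`);

  let context = initialContext;
  for (const skill of chain.executionOrder) {
    // Sequential on purpose: later steps read what earlier steps produced.
    const output = await handlers[skill](context);
    context = { ...context, ...output };
  }
  return context;
}

// Hypothetical placeholder handlers; real ones would call the skill logic.
const handlers = {
  'zoom-general': async () => ({ routed: true }),
  'zoom-oauth': async () => ({ token: 'placeholder-token' }),
  'zoom-rest-api': async (ctx) => ({ restAuthorized: Boolean(ctx.token) }),
  'zoom-webhooks': async () => ({ webhooksReady: true }),
};

// Order selected for "create meeting and track participant joins".
const chain = {
  executionOrder: ['zoom-general', 'zoom-oauth', 'zoom-rest-api', 'zoom-webhooks'],
};

runChain(chain, handlers).then((context) => console.log(context));
```

Running the steps one at a time means `zoom-oauth` finishes before `zoom-rest-api` needs its token.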

## Reference Architecture

```text
Client/API Caller
  -> Orchestrator API
      -> OAuth token manager
      -> REST API worker (create/update meetings)
      -> Persistence (meeting state + idempotency keys)
  <- immediate REST result

Zoom Event Pipeline
  Zoom -> Webhook ingress (signature verify + URL validation)
      -> Queue
      -> Event processors
      -> State projection / downstream notifications
```
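
The event pipeline separates accepting a delivery from acting on it. A minimal sketch of that split, assuming signature verification has already produced a boolean and that `event_ts` is a numeric timestamp; the in-memory `queue` and `projection` and all function names are hypothetical stand-ins for a durable queue and database:

```js
// Hypothetical in-memory stand-ins for a durable queue and a state store.
const queue = [];
const projection = new Map();

const STATUS_BY_EVENT = {
  'meeting.started': 'in_progress',
  'meeting.ended': 'ended',
};

// Ingress: reject unverified deliveries, enqueue the rest, return an HTTP status.
function ingest(event, isVerified) {
  if (!isVerified) return 401;
  queue.push(event);
  return 200;
}

// Processor: project one event onto the meeting's state.
function applyEvent(event) {
  const status = STATUS_BY_EVENT[event.event];
  if (!status) return;

  const id = String(event.payload.object.id);
  const current = projection.get(id);
  // Assumption: deliveries can arrive out of order, so older events are ignored.
  if (current && event.event_ts < current.lastEventTs) return;
  projection.set(id, { status, lastEventTs: event.event_ts });
}

// Worker loop body: process everything queued and report how many events were handled.
function drainQueue() {
  let processed = 0;
  while (queue.length > 0) {
    applyEvent(queue.shift());
    processed += 1;
  }
  return processed;
}
```

Because `ingest` does no downstream work, the webhook response stays fast even when processors are slow.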

## Minimal Runnable Example (Node.js)

```js
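// Requires Node.js 18+ (global fetch), the `express` package, and ES modules
// ("type": "module" in package.json, or a .mjs file).
import express from 'express';
import crypto from 'crypto';

const app = express();
app.use(express.json({
  // Keep the raw body: the webhook signature is checked against the bytes received.
  verify: (req, _res, buf) => {
    req.rawBody = buf.toString('utf8');
  },
}));

// In-memory state for the demo only; it is lost on restart.
const tokenCache = { accessToken: '', expiresAt: 0 };
const meetingStore = new Map();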

// Server-to-Server OAuth: reuse the cached token until 60 seconds before it expires.
async function getAccessToken() {
  const now = Date.now();
  if (tokenCache.accessToken && now < tokenCache.expiresAt - 60_000) {
    return tokenCache.accessToken;
  }

  const params = new URLSearchParams({
    grant_type: 'account_credentials',
    account_id: process.env.ZOOM_ACCOUNT_ID,
  });

  const basic = Buffer.from(`${process.env.ZOOM_CLIENT_ID}:${process.env.ZOOM_CLIENT_SECRET}`).toString('base64');
  const res = await fetch(`https://zoom.us/oauth/token?${params}`, {
    method: 'POST',
    headers: { Authorization: `Basic ${basic}` },
  });

  if (!res.ok) throw new Error(`token_exchange_failed:${res.status}`);
  const data = await res.json();

  tokenCache.accessToken = data.access_token;
  tokenCache.expiresAt = now + data.expires_in * 1000;
  return tokenCache.accessToken;
}

app.post('/api/meetings', async (req, res) => {
  try {
    // Check configuration first so a misconfigured server does not request a token.
    const hostUserId = process.env.ZOOM_HOST_USER_ID;
    if (!hostUserId) {
      return res.status(500).json({ error: 'missing_host_user_id', detail: 'Set ZOOM_HOST_USER_ID for S2S meeting creation' });
    }
    const token = await getAccessToken();

    const body = {
      topic: req.body.topic || 'Auto Meeting',
      type: 2, // scheduled meeting
      start_time: req.body.start_time,
      duration: req.body.duration || 30,
      timezone: req.body.timezone || 'UTC',
    };

    const z = await fetch(`https://api.zoom.us/v2/users/${encodeURIComponent(hostUserId)}/meetings`, {
      method: 'POST',
      headers: {
        Authorization: `Bearer ${token}`,
        'Content-Type': 'application/json',
      },
      body: JSON.stringify(body),
    });

    const data = await z.json();
    if (!z.ok) return res.status(z.status).json(data);

    meetingStore.set(String(data.id), { status: 'scheduled', topic: data.topic, participants: 0 });
    return res.status(201).json(data);
  } catch (err) {
    return res.status(500).json({ error: 'create_meeting_failed', detail: String(err) });
  }
});

function verifySignature(req) {
  const ts = req.headers['x-zm-request-timestamp'];
  const sig = req.headers['x-zm-signature'];
  const msg = `v0:${ts}:${req.rawBody || ''}`;
  const expected = `v0=${crypto.createHmac('sha256', process.env.ZOOM_WEBHOOK_SECRET).update(msg).digest('hex')}`;
  return sig === expected;
}

app.post('/webhooks/zoom', (req, res) => {
  if (req.body.event === 'endpoint.url_validation') {
    const plainToken = req.body.payload?.plainToken;
    const encryptedToken = crypto.createHmac('sha256', process.env.ZOOM_WEBHOOK_SECRET).update(plainToken).digest('hex');
    return res.json({ plainToken, encryptedToken });
  }

  if (!verifySignature(req)) return res.status(401).send('invalid_signature');

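  const evt = req.body.event;
  // Normalize to a string so webhook IDs match the keys stored by the REST route.
  const id = String(req.body.payload?.object?.id || '');
  if (id && !meetingStore.has(id)) meetingStore.set(id, { status: 'unknown', participants: 0 });

  // Events are applied inline without deduplication, so a redelivered event skews the count.
  const state = meetingStore.get(id);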
  if (state) {
    if (evt === 'meeting.started') state.status = 'in_progress';
    if (evt === 'meeting.ended') state.status = 'ended';
    if (evt === 'meeting.participant_joined') state.participants += 1;
    if (evt === 'meeting.participant_left') state.participants = Math.max(0, state.participants - 1);
  }

  return res.status(200).send('ok');
});

app.listen(process.env.PORT || 3001, () => {
  console.log('orchestrator listening');
});
```
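
To exercise `/webhooks/zoom` locally, a test client has to sign its payload the same way `verifySignature` checks it. A minimal sketch, assuming the server runs on the default port and the timestamp is Unix seconds; `buildSignedRequest` and `sendTestEvent` are hypothetical helpers, not part of any Zoom SDK:

```js
// Hypothetical helper: builds the body and headers that verifySignature expects.
async function buildSignedRequest(event, secret, ts = String(Math.floor(Date.now() / 1000))) {
  // Dynamic import keeps this helper usable from ES modules and CommonJS.
  const { createHmac } = await import('node:crypto');

  // Serialize once: the signed string and the sent body must be identical.
  const body = JSON.stringify(event);
  const digest = createHmac('sha256', secret).update(`v0:${ts}:${body}`).digest('hex');

  return {
    body,
    headers: {
      'Content-Type': 'application/json',
      'x-zm-request-timestamp': ts, // assumption: Unix seconds
      'x-zm-signature': `v0=${digest}`,
    },
  };
}

// Hypothetical helper: posts a signed event and returns the HTTP status.
async function sendTestEvent(event, url = 'http://localhost:3001/webhooks/zoom') {
  const { body, headers } = await buildSignedRequest(event, process.env.ZOOM_WEBHOOK_SECRET);
  const res = await fetch(url, { method: 'POST', headers, body });
  return res.status;
}
```

With the server running and the same `ZOOM_WEBHOOK_SECRET` set in both processes, `sendTestEvent({ event: 'meeting.started', payload: { object: { id: '123' } } })` should resolve to `200`; a different secret should give `401`.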

## Failure Handling Minimums

- REST call failures: retry with jitter for `429/5xx`; do not retry `4xx` business errors blindly.
- Webhook ingestion: always return `200` after durable enqueue or local persistence.
- Idempotency: dedupe by `event_id` or (`event`,`event_ts`,`meeting_uuid`) composite key.
- Reconciliation: periodic REST poll to repair missed webhook events.
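
A minimal sketch of the retry, idempotency, and reconciliation rules, using exponential backoff with full jitter. All function names and retry limits are hypothetical. It assumes `meeting_uuid` maps to `payload.object.uuid`, that participant events carry `participant.user_id`, and that `fetchStatus` wraps a REST lookup and returns a status in the local vocabulary (`scheduled`, `in_progress`, `ended`):

```js
const sleep = (ms) => new Promise((resolve) => setTimeout(resolve, ms));

// Hypothetical retry wrapper; `send` returns a fetch-style response. Limits are assumptions.
async function withRetry(send, { maxAttempts = 4, baseMs = 500, capMs = 8000 } = {}) {
  for (let attempt = 1; ; attempt += 1) {
    const res = await send();
    const retryable = res.status === 429 || res.status >= 500;
    if (!retryable || attempt >= maxAttempts) return res;
    // Full jitter: random delay between 0 and the capped exponential ceiling.
    const ceiling = Math.min(capMs, baseMs * 2 ** (attempt - 1));
    await sleep(Math.random() * ceiling);
  }
}

// Prefer event_id; otherwise fall back to the composite key.
function dedupeKey(body) {
  if (body.event_id) return `id:${body.event_id}`;
  const obj = body.payload?.object ?? {};
  // Assumption: participant.user_id separates two joins that share a timestamp.
  return JSON.stringify([body.event, body.event_ts, obj.uuid, obj.participant?.user_id]);
}

// Hypothetical in-memory store; production code needs a persistent one with expiry.
const seenKeys = new Set();

function isFirstDelivery(body) {
  const key = dedupeKey(body);
  if (seenKeys.has(key)) return false;
  seenKeys.add(key);
  return true;
}

// Overwrite local status with the polled status; return the IDs that changed.
async function reconcile(store, fetchStatus) {
  const repaired = [];
  for (const [id, state] of store) {
    if (state.status === 'ended') continue;
    const remote = await fetchStatus(id);
    if (remote && remote !== state.status) {
      state.status = remote;
      repaired.push(id);
    }
  }
  return repaired;
}
```

`withRetry` takes a function rather than a response so that each attempt issues a new request, for example `withRetry(() => fetch(url, options))`. It is safest around reads and updates, since a retried create can produce a duplicate meeting.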

## Environment Variables

- `ZOOM_ACCOUNT_ID`
- `ZOOM_CLIENT_ID`
- `ZOOM_CLIENT_SECRET`
- `ZOOM_HOST_USER_ID` (required for S2S meeting creation; do not rely on `me`)
- `ZOOM_WEBHOOK_SECRET` (HMAC key for signature verification and URL validation)
- `PORT` (optional; defaults to `3001`)
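
Checking these at startup surfaces a missing value before the first request instead of during it. A minimal sketch, assuming every variable except `PORT` is required; `loadConfig` and the returned field names are hypothetical:

```js
const REQUIRED_VARS = [
  'ZOOM_ACCOUNT_ID',
  'ZOOM_CLIENT_ID',
  'ZOOM_CLIENT_SECRET',
  'ZOOM_HOST_USER_ID',
  'ZOOM_WEBHOOK_SECRET',
];

// Hypothetical startup check: reports every missing or empty variable at once.
function loadConfig(env = process.env) {
  const missing = REQUIRED_VARS.filter((name) => !env[name]);
  if (missing.length > 0) throw new Error(`missing_env:${missing.join(',')}`);

  return {
    accountId: env.ZOOM_ACCOUNT_ID,
    clientId: env.ZOOM_CLIENT_ID,
    clientSecret: env.ZOOM_CLIENT_SECRET,
    hostUserId: env.ZOOM_HOST_USER_ID,
    webhookSecret: env.ZOOM_WEBHOOK_SECRET,
    port: Number(env.PORT || 3001), // same default as app.listen in the example
  };
}
```

Call `loadConfig()` once before `app.listen`. The error lists variable names only, so secret values stay out of the logs.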
