# Official Zoom Sample Repositories

Curated list of official Zoom developer repositories, organized by product or SDK.

---

## Meeting SDK

### Official Samples (by Zoom)

| Repository | Stars | Description |
|------------|-------|-------------|
| [meetingsdk-web-sample](https://github.com/zoom/meetingsdk-web-sample) | 643 | Web SDK sample (Component View and Client View) |
| [meetingsdk-web](https://github.com/zoom/meetingsdk-web) | 324 | npm package for embedding meetings |
| [meetingsdk-react-sample](https://github.com/zoom/meetingsdk-react-sample) | 177 | React integration sample |
| [meetingsdk-auth-endpoint-sample](https://github.com/zoom/meetingsdk-auth-endpoint-sample) | 124 | Generate Meeting SDK JWT signatures |
| [meetingsdk-angular-sample](https://github.com/zoom/meetingsdk-angular-sample) | 60 | Angular integration sample |
| [meetingsdk-vuejs-sample](https://github.com/zoom/meetingsdk-vuejs-sample) | 42 | Vue.js integration sample |
| [meetingsdk-javascript-sample](https://github.com/zoom/meetingsdk-javascript-sample) | 41 | Vanilla JavaScript sample |
| [meetingsdk-headless-linux-sample](https://github.com/zoom/meetingsdk-headless-linux-sample) | 3 | Headless Linux bot with Docker |

---

## Video SDK

### Official Samples (by Zoom)

| Repository | Stars | Description |
|------------|-------|-------------|
| [videosdk-web-sample](https://github.com/zoom/videosdk-web-sample) | 137 | Web Video SDK sample |
| [videosdk-web](https://github.com/zoom/videosdk-web) | 56 | npm package for custom video |
| [videosdk-auth-endpoint-sample](https://github.com/zoom/videosdk-auth-endpoint-sample) | 23 | Generate Video SDK JWT signatures |
| [videosdk-zoom-ui-toolkit-web](https://github.com/zoom/videosdk-zoom-ui-toolkit-web) | 17 | Prebuilt video chat UI |
| [videosdk-zoom-ui-toolkit-react-sample](https://github.com/zoom/videosdk-zoom-ui-toolkit-react-sample) | 17 | UI Toolkit in React |
| [videosdk-nextjs-quickstart](https://github.com/zoom/videosdk-nextjs-quickstart) | 16 | Next.js integration |
| [videosdk-zoom-ui-toolkit-javascript-sample](https://github.com/zoom/videosdk-zoom-ui-toolkit-javascript-sample) | 11 | UI Toolkit in vanilla JS |
| [VideoSDK-Web-Telehealth](https://github.com/zoom/VideoSDK-Web-Telehealth) | 11 | Telehealth starter kit |
| [videosdk-workshop](https://github.com/zoom/videosdk-workshop) | 9 | Workshop project |
| [videosdk-s3-cloud-recordings](https://github.com/zoom/videosdk-s3-cloud-recordings) | 8 | Auto-upload recordings to S3 |
| [videosdk-web-helloworld](https://github.com/zoom/videosdk-web-helloworld) | 4 | Minimal hello world |
| [videosdk-zoom-ui-toolkit-angular-sample](https://github.com/zoom/videosdk-zoom-ui-toolkit-angular-sample) | 4 | UI Toolkit in Angular |
| [videosdk-zoom-ui-toolkit-vuejs-sample](https://github.com/zoom/videosdk-zoom-ui-toolkit-vuejs-sample) | 3 | UI Toolkit in Vue.js |
| [videosdk-vue-nuxt-quickstart](https://github.com/zoom/videosdk-vue-nuxt-quickstart) | 1 | Vue/Nuxt quickstart |
| [videosdk-electron-sample](https://github.com/zoom/videosdk-electron-sample) | 1 | Electron sample |
| [videosdk-linux-raw-recording-sample](https://github.com/zoom/videosdk-linux-raw-recording-sample) | - | Linux headless raw data capture |

---

## REST API

### Official Samples (by Zoom)

| Repository | Stars | Description |
|------------|-------|-------------|
| [oauth-sample-app](https://github.com/zoom/oauth-sample-app) | 91 | Node.js OAuth sample |
| [server-to-server-oauth-starter-api](https://github.com/zoom/server-to-server-oauth-starter-api) | 54 | Server-to-Server (S2S) OAuth starter API |
| [api](https://github.com/zoom/api) | 44 | API v2 documentation |
| [user-level-oauth-starter](https://github.com/zoom/user-level-oauth-starter) | 27 | User-level OAuth starter |
| [server-to-server-oauth-token](https://github.com/zoom/server-to-server-oauth-token) | 15 | S2S token generation utility |
| [rivet-javascript](https://github.com/zoom/rivet-javascript) | 13 | Rivet API library (auth + webhooks + API) |
| [websocket-js-sample](https://github.com/zoom/websocket-js-sample) | 5 | WebSocket connection demo |
| [websocket-redis-example](https://github.com/zoom/websocket-redis-example) | 4 | WebSocket with Redis |
| [server-to-server-python-sample](https://github.com/zoom/server-to-server-python-sample) | 4 | Python S2S OAuth sample |
| [task-manager-sample](https://github.com/zoom/task-manager-sample) | 3 | Unified build flow showcase |
| [rivet-javascript-sample](https://github.com/zoom/rivet-javascript-sample) | 3 | Rivet standup bot sample |
| [sample-registration-app](https://github.com/zoom/sample-registration-app) | 3 | Webinar registration with rate limits |
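
Several of these samples exchange S2S OAuth credentials for an access token. A minimal sketch of that exchange, assuming the token URL `https://zoom.us/oauth/token`, the `account_credentials` grant type with an `account_id` parameter, HTTP Basic client authentication, and an `access_token` field in the response. These details and both function names are assumptions for illustration, not code from the samples.

```python
import base64
import json
import urllib.parse
import urllib.request

# Assumed token endpoint; confirm against the S2S OAuth samples.
TOKEN_URL = "https://zoom.us/oauth/token"


def build_token_request(account_id, client_id, client_secret):
    # Hypothetical helper: builds the POST request without sending it.
    credentials = base64.b64encode(f"{client_id}:{client_secret}".encode()).decode("ascii")
    # Assumed grant type and parameter name.
    body = urllib.parse.urlencode(
        {"grant_type": "account_credentials", "account_id": account_id}
    ).encode()
    headers = {
        "Authorization": f"Basic {credentials}",
        "Content-Type": "application/x-www-form-urlencoded",
    }
    return urllib.request.Request(TOKEN_URL, data=body, headers=headers, method="POST")


def fetch_access_token(request):
    # Hypothetical helper: sends the request and reads the assumed response field.
    with urllib.request.urlopen(request, timeout=10) as response:
        return json.load(response)["access_token"]
```

Keeping request construction separate from the network call lets you test the headers and body without real credentials.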

---

## Webhooks

### Official Samples (by Zoom)

| Repository | Stars | Description |
|------------|-------|-------------|
| [webhook-sample](https://github.com/zoom/webhook-sample) | 34 | Receive Zoom webhooks (Node.js) |
| [webhook-to-postgres](https://github.com/zoom/webhook-to-postgres) | 5 | Store webhooks in PostgreSQL |
| [zoom-webhook-verification-headers](https://github.com/zoom/zoom-webhook-verification-headers) | - | Custom header auth + webhook validation |
| [Go-Webhooks](https://github.com/zoom/Go-Webhooks) | - | Go/Fiber webhook listener |
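
Webhook validation, which these listeners have to handle, can be sketched with HMAC-SHA256. This sketch assumes the signed message has the form `v0:{timestamp}:{body}`, the signature header value is `v0=` followed by a hex digest, and the URL validation reply carries `plainToken` and `encryptedToken`. Those formats and the function names are assumptions for illustration, not code from the samples.

```python
import hashlib
import hmac


def _hmac_hex(secret_token: str, message: bytes) -> str:
    # Hex-encoded HMAC-SHA256 keyed with the webhook secret token.
    return hmac.new(secret_token.encode(), message, hashlib.sha256).hexdigest()


def verify_signature(secret_token, timestamp, raw_body, signature):
    # Hypothetical function. Assumed message format: v0:{timestamp}:{body}.
    message = b"v0:" + timestamp.encode() + b":" + raw_body
    expected = "v0=" + _hmac_hex(secret_token, message)
    # Constant-time comparison avoids leaking the digest through timing.
    return hmac.compare_digest(expected.encode(), signature.encode())


def url_validation_response(secret_token, plain_token):
    # Hypothetical function. Assumed field names for the validation reply.
    return {
        "plainToken": plain_token,
        "encryptedToken": _hmac_hex(secret_token, plain_token.encode()),
    }
```

The sketch takes the raw request bytes because parsing and re-serializing the JSON can change whitespace or key order, which changes the digest.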

---

## Zoom Apps SDK

### Official Samples (by Zoom)

| Repository | Stars | Description |
|------------|-------|-------------|
| [zoomapps-sample-js](https://github.com/zoom/zoomapps-sample-js) | 66 | Hello World Zoom App (vanilla JS) |
| [zoomapps-advancedsample-react](https://github.com/zoom/zoomapps-advancedsample-react) | 55 | Advanced React sample |
| [appssdk](https://github.com/zoom/appssdk) | 49 | Zoom Apps SDK npm package |
| [zoomapps-texteditor-vuejs](https://github.com/zoom/zoomapps-texteditor-vuejs) | 16 | Collaborate Mode text editor |
| [zoomapps-customlayout-js](https://github.com/zoom/zoomapps-customlayout-js) | 16 | Immersive Mode / Layers API |
| [zoomapps-workshop-sample](https://github.com/zoom/zoomapps-workshop-sample) | 6 | Getting-started workshop |
| [zoomapps-serverless-vuejs](https://github.com/zoom/zoomapps-serverless-vuejs) | 6 | Serverless on Firebase |
| [zoomapps-cameramode-vuejs](https://github.com/zoom/zoomapps-cameramode-vuejs) | 6 | Camera Mode + Immersive Mode |
| [arlo-meeting-assistant](https://github.com/zoom/arlo-meeting-assistant) | 2 | RTMS-powered meeting assistant |
| [meetingbot-recall-sample](https://github.com/zoom/meetingbot-recall-sample) | 2 | Meeting bot with Recall.ai + Claude |

---

## RTMS (Real-Time Media Streams)

### Official Samples (by Zoom)

| Repository | Stars | Description |
|------------|-------|-------------|
| [zoom-rtms](https://github.com/zoom/rtms) | 29 | Cross-platform RTMS wrapper (Node.js, Python, Go) |
| [rtms-samples](https://github.com/zoom/rtms-samples) | 22 | Official RTMS sample apps |
| [rtms-developer-preview-js](https://github.com/zoom/rtms-developer-preview-js) | 3 | Developer preview hello world |
| [rtms-sdk-cpp](https://github.com/zoom/rtms-sdk-cpp) | 2 | C++ RTMS SDK (librtmsdk) |
| [rtms-meeting-assistant-starter-kit](https://github.com/zoom/rtms-meeting-assistant-starter-kit) | 1 | Meeting assistant starter kit |
| [rtms-quickstart-js](https://github.com/zoom/rtms-quickstart-js) | 1 | Node.js quickstart |
| [zoom_rtms_langchain_sample](https://github.com/zoom/zoom_rtms_langchain_sample) | 1 | LangChain + transcripts for action items |

---

## Team Chat & Chatbots

### Official Samples (by Zoom)

| Repository | Stars | Description |
|------------|-------|-------------|
| [unsplash-chatbot](https://github.com/zoom/unsplash-chatbot) | 19 | Send Unsplash photos in Team Chat |
| [node.js-chatbot](https://github.com/zoom/node.js-chatbot) | 18 | Node.js chatbot library |
| [vote-chatbot](https://github.com/zoom/vote-chatbot) | 10 | Voting bot for Team Chat |
| [catbot](https://github.com/zoom/catbot) | 9 | Cat photo bot |
| [node.js-chatbot-cli](https://github.com/zoom/node.js-chatbot-cli) | 8 | Chatbot CLI tool |
| [zoom-chatbot-claude-sample](https://github.com/zoom/zoom-chatbot-claude-sample) | 6 | Anthropic Claude in Team Chat |
| [Zoom-Chat-Neural-Search-Assistant-Sample](https://github.com/zoom/Zoom-Chat-Neural-Search-Assistant-Sample) | 2 | Cerebras + Exa search bot |
| [zoom-team-chat-shortcut-sample](https://github.com/zoom/zoom-team-chat-shortcut-sample) | 1 | Recording management shortcut |
| [zoom-teams-chat-snowflake-sample](https://github.com/zoom/zoom-teams-chat-snowflake-sample) | 1 | Snowflake + Cortex integration |
| [zoom-erp-chatbot-sample](https://github.com/zoom/zoom-erp-chatbot-sample) | 1 | Oracle ERP integration |
| [chatbot-nodejs-quickstart](https://github.com/zoom/chatbot-nodejs-quickstart) | - | Node.js chatbot quickstart |
| [chatbot-python-sample](https://github.com/zoom/chatbot-python-sample) | - | Python chatbot with threading |

---

## Cobrowse SDK

### Official Samples (by Zoom)

| Repository | Stars | Description |
|------------|-------|-------------|
| [cobrowsesdk-auth-endpoint-sample](https://github.com/zoom/cobrowsesdk-auth-endpoint-sample) | 2 | JWT generation for Cobrowse |
| [CobrowseSDK-Quickstart](https://github.com/zoom/CobrowseSDK-Quickstart) | 1 | Cobrowse SDK quickstart |

---

## Tooling & Utilities

### Official Tools (by Zoom)

| Repository | Stars | Description |
|------------|-------|-------------|
| [probesdk-web](https://github.com/zoom/probesdk-web) | 3 | Test device, network, and server connection |

---
