# Distributed Meeting Creation and Event Processing with Fallbacks

Use this architecture for high-volume meeting creation with resilient event processing.

## Core Architectural Considerations

1. **Separation of planes**
   - Command plane: REST meeting creation/update APIs.
   - Event plane: webhook ingestion and async projection.

2. **Idempotency and dedupe**
   - Require a caller-provided idempotency key on every create request.
   - Dedupe webhook events by a stable event key.

3. **Token isolation**
   - Route all token access through a central token broker, and guard refreshes with a distributed lock (Redis lock or Postgres advisory lock).

4. **Backpressure and queueing**
   - Queue all webhook events and meeting commands.
   - Move poison messages to a dead letter queue (DLQ).

5. **Fallback mechanisms**
   - Retry retriable failures (`429/5xx/network`) with exponential backoff + jitter.
   - Wrap the Zoom API dependency in a circuit breaker.
   - Run a reconciliation poller to repair state when webhook delivery is delayed or missed.
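
An idempotency key only prevents duplicates if checking and reserving it is one atomic step; a separate read and write lets two concurrent requests both see "not found". A minimal sketch of an atomic claim, assuming a hypothetical `InMemoryClaims` class as a stand-in for the shared store:

```ts
type Claim<T> =
  | { state: 'claimed' } // caller owns the key and should do the work
  | { state: 'in_flight' } // another caller is working on it
  | { state: 'done'; result: T }; // work finished earlier; reuse the result

// Hypothetical in-memory stand-in for Redis/Postgres. claim() is atomic here
// only because it is synchronous and runs inside one process.
class InMemoryClaims<T> {
  private entries = new Map<string, { done: boolean; result?: T }>();

  claim(key: string): Claim<T> {
    const entry = this.entries.get(key);
    if (!entry) {
      this.entries.set(key, { done: false });
      return { state: 'claimed' };
    }
    return entry.done ? { state: 'done', result: entry.result as T } : { state: 'in_flight' };
  }

  // store the result so later callers with the same key receive it
  complete(key: string, result: T): void {
    this.entries.set(key, { done: true, result });
  }

  // drop the reservation after a failure so the key can be retried
  release(key: string): void {
    this.entries.delete(key);
  }
}
```

Across processes, the same reservation could be built on Redis `SET key value NX` or Postgres `INSERT ... ON CONFLICT DO NOTHING`. The in-flight marker would also need an expiry so a crashed owner does not block the key forever.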

## Reference Topology

```text
API Gateway
  -> Meeting Command Service
      -> Idempotency Store (Redis/Postgres)
      -> Token Broker
      -> Zoom REST API
      -> Outbox/Event Bus

Webhook Ingress
  -> Signature Verify + URL Validation
  -> Queue (Kafka/SQS/Rabbit)
  -> Projection Workers
  -> Meeting State Store

Recovery Services
  -> Retry Worker
  -> Reconciliation Poller (REST pull)
  -> Dead Letter Reprocessor
```
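
The `Outbox/Event Bus` hop exists so that a saved meeting and its event cannot diverge when the bus is down. One way to sketch it, assuming a hypothetical `InMemoryMeetingDb` in place of a transactional database and a synchronous `publish` callback that returns `false` on failure:

```ts
type OutboxRow = { topic: string; payload: object; sent: boolean };

// Hypothetical stand-in for a database; a real one would wrap both writes
// in saveCreated() in a single transaction.
class InMemoryMeetingDb {
  meetings = new Map<string, { id: number }>();
  outbox: OutboxRow[] = [];

  saveCreated(idempotencyKey: string, meeting: { id: number }): void {
    this.meetings.set(idempotencyKey, meeting);
    this.outbox.push({ topic: 'meeting.created', payload: { meetingId: meeting.id }, sent: false });
  }
}

// Publishes unsent rows in insertion order and returns how many went out.
// Stops at the first failure so later rows do not overtake earlier ones.
function relayOutbox(db: InMemoryMeetingDb, publish: (topic: string, payload: object) => boolean): number {
  let sent = 0;
  for (const row of db.outbox) {
    if (row.sent) continue;
    if (!publish(row.topic, row.payload)) break;
    row.sent = true;
    sent += 1;
  }
  return sent;
}
```

A crash between `publish` and marking the row as sent republishes that row, so consumers still need to dedupe.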

## Command Plane Example (Meeting Creation Service)

```ts
type CreateMeetingInput = {
  idempotencyKey: string;
  hostUserId: string; // explicit user for S2S
  topic: string;
  startTime: string;
  duration: number;
};

type QueuePublisher = { publish: (topic: string, payload: object) => Promise<void> };
type IdempotencyStore = {
  get: (key: string) => Promise<object | null>;
  put: (key: string, value: object, ttlSec: number) => Promise<void>;
};

export async function createMeetingCommand(
  input: CreateMeetingInput,
  deps: {
    tokenBroker: { getToken: () => Promise<string> };
    idempotency: IdempotencyStore;
    queue: QueuePublisher;
    breaker: CircuitBreaker;
  },
) {
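  // get-then-put is not atomic: concurrent requests with the same key can both pass
  // this check, so serialize per key or reserve the key atomically in the store
  const cached = await deps.idempotency.get(input.idempotencyKey);
  if (cached) return cached;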

  if (!deps.breaker.canCall()) {
    // degraded mode: queue command for delayed processing
    await deps.queue.publish('meeting.create.delayed', input);
    return { accepted: true, mode: 'degraded_queued' };
  }

  const op = async () => {
    const token = await deps.tokenBroker.getToken();
    const res = await fetch(
      `https://api.zoom.us/v2/users/${encodeURIComponent(input.hostUserId)}/meetings`,
      {
        method: 'POST',
        headers: {
          Authorization: `Bearer ${token}`,
          'Content-Type': 'application/json',
        },
        body: JSON.stringify({
          topic: input.topic,
          type: 2,
          start_time: input.startTime,
          duration: input.duration,
        }),
      },
    );
    if (!res.ok) {
      const err = new Error(`zoom_create_failed:${res.status}`);
      (err as any).status = res.status;
      throw err;
    }
    return res.json();
  };

  try {
    const created = await retry(
      op,
      { retries: 4, baseMs: 300, maxMs: 5000 },
      (e) => [429, 500, 502, 503, 504].includes((e as any).status),
    );

    deps.breaker.recordSuccess();
    await deps.idempotency.put(input.idempotencyKey, created, 3600);
    await deps.queue.publish('meeting.created', { meetingId: created.id, hostUserId: input.hostUserId });
    return created;
  } catch (e) {
    deps.breaker.recordFailure();
    throw e;
  }
}
```

## Event Plane Example (Webhook Ingress + Queue + Projection)

```ts
import crypto from 'crypto';

// `QueuePublisher` and `IdempotencyStore` are the types from the command plane example.

export function verifyWebhook(rawBody: string, ts: string, sig: string, secret: string): boolean {
  // reject stale requests to reduce replay risk
  const nowSec = Math.floor(Date.now() / 1000);
  const tsSec = Number(ts || 0);
  if (!Number.isFinite(tsSec) || Math.abs(nowSec - tsSec) > 300) return false;

  const msg = `v0:${ts}:${rawBody}`;
  const expected = `v0=${crypto.createHmac('sha256', secret).update(msg).digest('hex')}`;
  return sig === expected;
}

export async function ingestWebhook(req: any, res: any, queue: QueuePublisher, secret: string) {
  if (req.body.event === 'endpoint.url_validation') {
    const plainToken = req.body.payload?.plainToken;
    const encryptedToken = crypto.createHmac('sha256', secret).update(plainToken).digest('hex');
    return res.json({ plainToken, encryptedToken });
  }

  const ts = String(req.headers['x-zm-request-timestamp'] || '');
  const sig = String(req.headers['x-zm-signature'] || '');
  const raw = String(req.rawBody || '');
  if (!verifyWebhook(raw, ts, sig, secret)) return res.status(401).send('invalid_signature');

  try {
    // durable write first, then ack
    await queue.publish('zoom.webhook.raw', req.body);
    return res.status(200).send('ok');
  } catch {
    // non-200 triggers Zoom retry for at-least-once delivery
    return res.status(503).send('queue_unavailable');
  }
}

export async function projectEvent(evt: any, stateStore: any, dedupe: IdempotencyStore) {
  const dedupeKey = `${evt.event}:${evt.event_ts}:${evt.payload?.object?.uuid || evt.payload?.object?.id || 'unknown'}`;
  const seen = await dedupe.get(dedupeKey);
  if (seen) return;

  const id = String(evt.payload?.object?.id || '');
  const current = (await stateStore.get(id)) || { status: 'unknown', participants: 0, lastEventTs: 0 };
  if (evt.event_ts < current.lastEventTs) {
    await dedupe.put(dedupeKey, { stale: true }, 86400);
    return;
  } // stale event guard

  if (evt.event === 'meeting.started') current.status = 'in_progress';
  if (evt.event === 'meeting.ended') current.status = 'ended';
  if (evt.event === 'meeting.participant_joined') current.participants += 1;
  if (evt.event === 'meeting.participant_left') current.participants = Math.max(0, current.participants - 1);
  current.lastEventTs = evt.event_ts;

  await stateStore.put(id, current);
  await dedupe.put(dedupeKey, { ok: true }, 86400);
}
```

### Express raw-body setup (required for signature verification)

```ts
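import express from 'express';

const app = express();
app.use(express.json({
  // keep the unparsed body for HMAC verification
  verify: (req: any, _res, buf) => {
    req.rawBody = buf.toString('utf8');
  },
}));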
```
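
The signature covers the exact request text, so re-serializing the parsed body can change it. A small sketch of the effect, where the `signWebhook` helper, the body, the timestamp, and the secret are all made-up test values:

```ts
import { createHmac } from 'crypto';

// Hypothetical test helper: builds a signature in the v0 format that verifyWebhook expects.
function signWebhook(body: string, ts: string, secret: string): string {
  const msg = `v0:${ts}:${body}`;
  return `v0=${createHmac('sha256', secret).update(msg).digest('hex')}`;
}

const receivedBody = '{ "event": "meeting.started" }'; // placeholder payload with whitespace
const reserializedBody = JSON.stringify(JSON.parse(receivedBody)); // whitespace is dropped

const receivedSig = signWebhook(receivedBody, '1700000000', 'test-secret');
const reserializedSig = signWebhook(reserializedBody, '1700000000', 'test-secret');
console.log(receivedSig === reserializedSig); // false
```

The same helper can sign fixtures for local ingress tests, provided the timestamp falls inside the 300-second window.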

## Retry + Circuit Breaker Example (TypeScript)

```ts
type RetryOptions = {
  retries: number;
  baseMs: number;
  maxMs: number;
};

function sleep(ms: number) {
  return new Promise((r) => setTimeout(r, ms));
}

function backoff(attempt: number, baseMs: number, maxMs: number) {
  const exp = Math.min(maxMs, baseMs * 2 ** attempt);
  const jitter = Math.floor(Math.random() * Math.min(250, exp / 4));
  return exp + jitter;
}

export async function retry<T>(fn: () => Promise<T>, opts: RetryOptions, isRetriable: (e: any) => boolean): Promise<T> {
  let lastErr: any;
  for (let i = 0; i <= opts.retries; i += 1) {
    try {
      return await fn();
    } catch (e) {
      lastErr = e;
      if (i === opts.retries || !isRetriable(e)) break;
      await sleep(backoff(i, opts.baseMs, opts.maxMs));
    }
  }
  throw lastErr;
}

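// Opens after `threshold` consecutive failures. State is per process, so each replica trips independently.
export class CircuitBreaker {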
  private failures = 0;
  private openUntil = 0;

  constructor(private threshold = 5, private coolDownMs = 15_000) {}

  canCall() {
    return Date.now() > this.openUntil;
  }

  recordSuccess() {
    this.failures = 0;
  }

  recordFailure() {
    this.failures += 1;
    if (this.failures >= this.threshold) {
      this.openUntil = Date.now() + this.coolDownMs;
    }
  }
}
```
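
`CircuitBreaker` admits every caller as soon as the cool-down ends, which can flood a dependency that is still recovering. A sketch of a half-open variant that admits one probe per cool-down window; the `HalfOpenBreaker` name and the injectable `now` clock are assumptions added for illustration:

```ts
type BreakerState = 'closed' | 'open' | 'half_open';

// Hypothetical variant with the same three methods as CircuitBreaker.
class HalfOpenBreaker {
  private state: BreakerState = 'closed';
  private failures = 0;
  private nextProbeAt = 0;
  private threshold: number;
  private coolDownMs: number;
  private now: () => number;

  constructor(threshold = 5, coolDownMs = 15_000, now: () => number = () => Date.now()) {
    this.threshold = threshold;
    this.coolDownMs = coolDownMs;
    this.now = now;
  }

  canCall(): boolean {
    if (this.state === 'closed') return true;
    if (this.now() < this.nextProbeAt) return false;
    // admit one probe; if it never reports back, another is allowed after the next cool-down
    this.state = 'half_open';
    this.nextProbeAt = this.now() + this.coolDownMs;
    return true;
  }

  recordSuccess(): void {
    this.state = 'closed';
    this.failures = 0;
  }

  recordFailure(): void {
    this.failures += 1;
    // a failed probe reopens immediately; otherwise wait for the threshold
    if (this.state === 'half_open' || this.failures >= this.threshold) {
      this.state = 'open';
      this.nextProbeAt = this.now() + this.coolDownMs;
    }
  }
}
```

Because `canCall()` now consumes the probe slot, it should be called once per attempted request.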

## Reconciliation Poller Example (Fallback for Missed Events)

```ts
export async function reconcileMeetingState(
  meetingId: string,
  hostUserId: string,
  deps: {
    tokenBroker: { getToken: () => Promise<string> };
    stateStore: { get: (id: string) => Promise<any>; put: (id: string, v: any) => Promise<void> };
  },
) {
  const token = await deps.tokenBroker.getToken();
  const res = await fetch(`https://api.zoom.us/v2/meetings/${encodeURIComponent(meetingId)}`, {
    headers: { Authorization: `Bearer ${token}` },
  });
  if (!res.ok) return;

  const apiState = await res.json();
  const projected = (await deps.stateStore.get(meetingId)) || {};
  const merged = {
    ...projected,
    status: apiState.status || projected.status,
    topic: apiState.topic || projected.topic,
    hostId: hostUserId,
    reconciledAt: Date.now(),
  };
  await deps.stateStore.put(meetingId, merged);
}
```

## Distributed Coordination and Load-Balancing Considerations

- Partition command/event streams by `meetingId` or `hostUserId` so all updates for one meeting land on the same consumer shard.
- Use a distributed lock for shared singleton jobs (token refresh rotation, reconciliation scheduler leader).
- Keep webhook ingress stateless so horizontal autoscaling is safe behind L4/L7 load balancers.
- Apply queue consumer concurrency limits to protect downstream Zoom API quotas.
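
Partitioning comes down to a stable key and a deterministic hash. A minimal sketch, assuming FNV-1a as the hash and hypothetical `partitionKey` and `shardFor` helpers:

```ts
// 32-bit FNV-1a over UTF-16 code units (matches byte-wise FNV-1a for ASCII keys).
function fnv1a32(input: string): number {
  let hash = 0x811c9dc5;
  for (let i = 0; i < input.length; i += 1) {
    hash ^= input.charCodeAt(i);
    hash = Math.imul(hash, 0x01000193);
  }
  return hash >>> 0;
}

// Hypothetical helper: prefer the meeting ID, fall back to the host when it is absent.
function partitionKey(msg: { meetingId?: string; hostUserId: string }): string {
  return msg.meetingId ? `meeting:${msg.meetingId}` : `host:${msg.hostUserId}`;
}

// Hypothetical helper: maps a key to a shard index in [0, shardCount).
function shardFor(key: string, shardCount: number): number {
  return fnv1a32(key) % shardCount;
}
```

Brokers usually handle the placement once given the key (a Kafka record key, an SQS FIFO message group ID). With modulo hashing, changing `shardCount` remaps most keys, so per-meeting ordering can break briefly during a resize.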

### Redis-Style Lock Skeleton

```ts
export async function withLock(lock: { acquire: (k: string, ttlMs: number) => Promise<boolean>; release: (k: string) => Promise<void> }, key: string, fn: () => Promise<void>) {
  const got = await lock.acquire(key, 10_000);
  if (!got) return;
  try {
    await fn();
  } finally {
    await lock.release(key);
  }
}
```
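
If a holder outlives its TTL, a plain delete on release removes the lock that another instance has since acquired. A sketch of an owner-checked lock, assuming a hypothetical `createOwnedLock` factory, a shared `Map` in place of Redis, and an injectable clock:

```ts
type LockEntry = { owner: string; expiresAtMs: number };

// Hypothetical factory; `owner` should be unique per acquirer (e.g. a random UUID).
function createOwnedLock(store: Map<string, LockEntry>, owner: string, now: () => number = () => Date.now()) {
  return {
    // succeeds only when the key is free or its previous holder has expired
    tryAcquire(key: string, ttlMs: number): boolean {
      const held = store.get(key);
      if (held && held.expiresAtMs > now()) return false;
      store.set(key, { owner, expiresAtMs: now() + ttlMs });
      return true;
    },

    // deletes the key only when it still belongs to this owner
    releaseIfOwner(key: string): boolean {
      if (store.get(key)?.owner !== owner) return false;
      return store.delete(key);
    },
  };
}
```

On Redis, the acquire step maps to `SET key owner NX PX ttl`, and the release step needs an atomic compare-and-delete, commonly a short Lua script.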

## Token Broker Example (Cached Refresh + Distributed Lock)

```ts
type CachedToken = { accessToken: string; expiresAtMs: number };

export class TokenBroker {
  constructor(
    private cache: { get: (k: string) => Promise<CachedToken | null>; put: (k: string, v: CachedToken, ttlSec: number) => Promise<void> },
    private lock: { acquire: (k: string, ttlMs: number) => Promise<boolean>; release: (k: string) => Promise<void> },
    private fetchToken: () => Promise<{ access_token: string; expires_in: number }>,
  ) {}

  async getToken(): Promise<string> {
    const cached = await this.cache.get('zoom:s2s-token');
    const now = Date.now();
    if (cached && cached.expiresAtMs - now > 60_000) {
      return cached.accessToken;
    }

    const gotLock = await this.lock.acquire('zoom:s2s-token:refresh', 10_000);
    if (!gotLock) {
      await sleep(200);
      const retryCached = await this.cache.get('zoom:s2s-token');
      if (retryCached && retryCached.expiresAtMs - Date.now() > 30_000) {
        return retryCached.accessToken;
      }
      throw new Error('token_refresh_lock_contention');
    }

    try {
      const fresh = await this.fetchToken();
      const value = {
        accessToken: fresh.access_token,
        expiresAtMs: Date.now() + fresh.expires_in * 1000,
      };
      await this.cache.put('zoom:s2s-token', value, Math.max(60, fresh.expires_in - 90));
      return value.accessToken;
    } finally {
      await this.lock.release('zoom:s2s-token:refresh');
    }
  }
}
```

## High-Volume Create Worker (Concurrency + Rate Protection)

```ts
type CreateJob = CreateMeetingInput & { attempts: number };

// Allows bursts up to `capacity`, then `refillPerSec` calls per second on average.
class TokenBucket {
  private tokens: number;
  private lastRefill = Date.now();

  constructor(private readonly capacity: number, private readonly refillPerSec: number) {
    this.tokens = capacity;
  }

  async take() {
    while (true) {
      const now = Date.now();
      const elapsedSec = (now - this.lastRefill) / 1000;
      this.tokens = Math.min(this.capacity, this.tokens + elapsedSec * this.refillPerSec);
      this.lastRefill = now;
      if (this.tokens >= 1) {
        this.tokens -= 1;
        return;
      }
      await sleep(100);
    }
  }
}

export async function runCreateWorker(
  queue: { receiveBatch: (n: number) => Promise<CreateJob[]>; ack: (job: CreateJob) => Promise<void>; retryLater: (job: CreateJob, delayMs: number) => Promise<void> },
  deps: {
    createMeeting: (job: CreateJob) => Promise<void>;
    breaker: CircuitBreaker;
    limiter: TokenBucket;
  },
  concurrency = 8,
) {
  while (true) {
    const jobs = await queue.receiveBatch(concurrency);
    await Promise.all(jobs.map(async (job) => {
      if (!deps.breaker.canCall()) {
        await queue.retryLater(job, 30_000);
        return;
      }

      try {
        await deps.limiter.take();
        await deps.createMeeting(job);
        deps.breaker.recordSuccess();
        await queue.ack(job);
      } catch (e: any) {
        deps.breaker.recordFailure();
        const delay = backoff(job.attempts, 500, 60_000);
        await queue.retryLater({ ...job, attempts: job.attempts + 1 }, delay);
      }
    }));
  }
}
```
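
`TokenBucket` lives in one process, so N replicas together send up to N times its refill rate. A sketch of splitting a shared budget across replicas; the `perWorkerBucket` helper, the headroom factor, and the example numbers are placeholders, not Zoom's published limits:

```ts
// Hypothetical helper: divides a shared per-second budget evenly across workers.
function perWorkerBucket(sharedLimitPerSec: number, workerCount: number, headroom = 0.8) {
  if (workerCount < 1) throw new Error('workerCount must be at least 1');
  const refillPerSec = (sharedLimitPerSec * headroom) / workerCount;
  // capacity of at least 1, otherwise take() could never hand out a token
  const capacity = Math.max(1, Math.floor(refillPerSec));
  return { capacity, refillPerSec };
}

// placeholder values: 20 requests/s shared by 4 workers, 50% headroom
const bucketConfig = perWorkerBucket(20, 4, 0.5); // { capacity: 2, refillPerSec: 2.5 }
```

A static split has to be recomputed when replicas autoscale; a limiter backed by a shared store avoids that at the cost of a round trip per call.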

## Reconciliation Scheduler (Lag Detection + Leader Election)

```ts
export async function reconcileLaggingMeetings(
  deps: {
    lock: { acquire: (k: string, ttlMs: number) => Promise<boolean>; release: (k: string) => Promise<void> };
    stateStore: { listLagging: (ageMs: number, limit: number) => Promise<Array<{ meetingId: string; hostUserId: string }>> };
    reconcile: (meetingId: string, hostUserId: string) => Promise<void>;
  },
) {
  await withLock(deps.lock, 'zoom:reconcile:leader', async () => {
    const lagging = await deps.stateStore.listLagging(5 * 60_000, 250);
    for (const item of lagging) {
      await deps.reconcile(item.meetingId, item.hostUserId);
    }
  });
}
```
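
`listLagging` is left to the state store. One plausible definition of "lagging" is a meeting that has not ended and has seen neither an event nor a reconciliation within `ageMs`. A sketch under that assumption, with a hypothetical `selectLagging` helper and timestamps assumed to be epoch milliseconds:

```ts
// Assumed record shape for this sketch.
type ProjectedMeeting = {
  meetingId: string;
  hostUserId: string;
  status: string;
  lastEventTs: number;
  reconciledAt?: number;
};

// Hypothetical helper: returns up to `limit` quiet, unfinished meetings, oldest first.
function selectLagging(meetings: ProjectedMeeting[], nowMs: number, ageMs: number, limit: number) {
  const lastTouched = (m: ProjectedMeeting) => Math.max(m.lastEventTs, m.reconciledAt ?? 0);
  return meetings
    .filter((m) => m.status !== 'ended' && nowMs - lastTouched(m) > ageMs)
    .sort((a, b) => lastTouched(a) - lastTouched(b))
    .slice(0, limit)
    .map(({ meetingId, hostUserId }) => ({ meetingId, hostUserId }));
}
```

Counting `reconciledAt` keeps a quiet but healthy meeting from being polled on every run.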

## DLQ Replay Worker

```ts
export async function replayDlq(
  dlq: { receiveBatch: (n: number) => Promise<any[]>; ack: (msg: any) => Promise<void>; moveBack: (topic: string, msg: any) => Promise<void> },
  topic = 'meeting.create.delayed',
) {
  const failed = await dlq.receiveBatch(100);
  for (const msg of failed) {
    await dlq.moveBack(topic, { ...msg, replayedAt: Date.now() });
    await dlq.ack(msg);
  }
}
```

## Distributed State Rules

- Meeting state is event-sourced or projection-based, not only request-response based.
- Persist `last_seen_event_ts` and status transitions to handle out-of-order events.
- Add monotonic transition guards (e.g., do not move `ended -> in_progress`).
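
A monotonic guard can be written as a rank comparison, which makes the final status independent of delivery order. A minimal sketch, assuming the three status values used in `projectEvent`, state tracked per meeting instance, and a hypothetical `nextStatus` helper:

```ts
type MeetingStatus = 'unknown' | 'in_progress' | 'ended';

// Assumed ordering: a status may only be replaced by a higher-ranked one.
const STATUS_RANK: Record<MeetingStatus, number> = { unknown: 0, in_progress: 1, ended: 2 };

// Hypothetical helper: returns the status to persist for one meeting instance.
function nextStatus(current: MeetingStatus, incoming: MeetingStatus): MeetingStatus {
  return STATUS_RANK[incoming] > STATUS_RANK[current] ? incoming : current;
}

// `meeting.ended` delivered before `meeting.started` still settles on 'ended'
const outOfOrder: MeetingStatus[] = ['ended', 'in_progress'];
const settled = outOfOrder.reduce<MeetingStatus>((cur, inc) => nextStatus(cur, inc), 'unknown'); // 'ended'
```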

## Fallback Matrix

| Failure | Primary response | Fallback |
|---|---|---|
| Token refresh failure | Retry token exchange | Fail fast + alert + pause new create requests |
| REST `429` / `5xx` | Retry with backoff | Queue command for delayed retry |
| Webhook verification failure | Reject with `401` | Alert security pipeline |
| Webhook processor down | Buffer in queue | DLQ + replay job |
| Missing webhook event | Detect via reconciliation lag | REST poll and repair projection |
| Dependency outage | Open circuit breaker | Serve degraded status + queued commands |
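
The REST and dependency-outage rows can be collapsed into one decision function so every caller applies the same policy. A sketch, where the `chooseFallback` helper, the action names, and the `network` flag are assumptions for illustration:

```ts
type CallFailure = { status?: number; network?: boolean }; // assumed error shape
type FallbackAction = 'retry_backoff' | 'queue_delayed' | 'degraded_queued' | 'fail';

// Hypothetical helper: `attempt` counts retries already made for this call.
function chooseFallback(failure: CallFailure, attempt: number, maxRetries: number, breakerOpen: boolean): FallbackAction {
  const status = failure.status ?? 0;
  const retriable = failure.network === true || status === 429 || status >= 500;
  if (!retriable) return 'fail'; // retrying the same request is unlikely to help
  if (breakerOpen) return 'degraded_queued'; // dependency outage row
  return attempt < maxRetries ? 'retry_backoff' : 'queue_delayed'; // 429 / 5xx row
}
```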
