# Cross-Product Environment Variables (Hub)

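Use this file as a normalization map: it lists the common environment variable names, the Zoom products that typically use them, and where each value comes from. Product-specific details are maintained in each product skill's own reference.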

## Common `.env` keys

| Variable | Typical products | Where to find it |
| --- | --- | --- |
| `ZOOM_CLIENT_ID` | OAuth, REST API, Team Chat, WebSockets, RTMS (OAuth mode), Contact Center APIs | Zoom Marketplace -> your app -> App Credentials |
| `ZOOM_CLIENT_SECRET` | OAuth, REST API, Team Chat, WebSockets, RTMS (OAuth mode), Contact Center APIs | Zoom Marketplace -> your app -> App Credentials |
| `ZOOM_ACCOUNT_ID` | Server-to-Server OAuth flows | Zoom Marketplace -> Server-to-Server OAuth app credentials |
| `ZOOM_REDIRECT_URI` | User-level OAuth apps | Zoom Marketplace -> OAuth redirect/allow list |
| `ZOOM_WEBHOOK_SECRET` / `WEBHOOK_SECRET_TOKEN` | Webhooks and event validation | Zoom Marketplace -> Event Subscriptions -> Secret Token |
| `ZOOM_SDK_KEY` / `ZOOM_SDK_SECRET` | Meeting SDK or SDK-based products | Zoom Marketplace -> SDK app credentials |
| `ZOOM_VIDEO_SDK_KEY` / `ZOOM_VIDEO_SDK_SECRET` | Video SDK and UI Toolkit | Zoom Marketplace -> Video SDK app credentials |
| `PROBE_JS_URL` / `PROBE_WASM_URL` | Probe SDK | Probe SDK assets hosted by your app or CDN (or bundler output paths) |
| `PROBE_DOMAIN` / `PROBE_CONNECT_TIMEOUT_MS` | Probe SDK | Your product policy and Probe SDK diagnostics configuration |
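
One way to apply this table is to validate the keys an integration needs at startup. Below is a minimal sketch, assuming the `.env` file has already been loaded into the process environment. The profile names, the per-profile key groupings, and the `lookup` and `load_config` helpers are hypothetical. Treating `WEBHOOK_SECRET_TOKEN` as an alias of `ZOOM_WEBHOOK_SECRET` is also an assumption, based on both names pointing at the same Secret Token; the other slash-separated rows are treated as distinct variables.

```python
import os
from typing import Dict, Mapping, Optional

# Hypothetical profiles; the groupings are inferred from the table, so
# confirm them against each product reference.
REQUIRED_KEYS = {
    "server_to_server_oauth": ["ZOOM_CLIENT_ID", "ZOOM_CLIENT_SECRET", "ZOOM_ACCOUNT_ID"],
    "user_oauth": ["ZOOM_CLIENT_ID", "ZOOM_CLIENT_SECRET", "ZOOM_REDIRECT_URI"],
    "webhooks": ["ZOOM_WEBHOOK_SECRET"],
    "meeting_sdk": ["ZOOM_SDK_KEY", "ZOOM_SDK_SECRET"],
    "video_sdk": ["ZOOM_VIDEO_SDK_KEY", "ZOOM_VIDEO_SDK_SECRET"],
}

# Assumption: both names hold the same webhook Secret Token.
ALIASES = {"ZOOM_WEBHOOK_SECRET": ["WEBHOOK_SECRET_TOKEN"]}


def lookup(key: str, env: Mapping[str, str]) -> Optional[str]:
    """Hypothetical helper: first non-blank value among a key and its aliases."""
    for name in [key, *ALIASES.get(key, [])]:
        value = env.get(name, "").strip()
        if value:
            return value
    return None


def load_config(profile: str, env: Optional[Mapping[str, str]] = None) -> Dict[str, str]:
    """Hypothetical helper: resolve a profile's keys or report every missing one."""
    source = os.environ if env is None else env
    config: Dict[str, str] = {}
    missing = []
    for key in REQUIRED_KEYS[profile]:
        value = lookup(key, source)
        if value is None:
            missing.append(key)
        else:
            config[key] = value
    if missing:
        # Only key names are reported, never secret values.
        raise RuntimeError(f"{profile}: missing {', '.join(missing)}")
    return config


# Placeholder value: the alias is returned under the canonical key name.
webhook_config = load_config("webhooks", {"WEBHOOK_SECRET_TOKEN": "placeholder-token"})
print(sorted(webhook_config))  # ['ZOOM_WEBHOOK_SECRET']
```

Resolving aliases in one place lets the rest of the code read a single canonical name, and listing all missing keys in one error avoids fixing them one restart at a time.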

## Product references

- [../../zoom-apps-sdk/references/environment-variables.md](../../zoom-apps-sdk/references/environment-variables.md)
- [../../cobrowse-sdk/references/environment-variables.md](../../cobrowse-sdk/references/environment-variables.md)
- [../../meeting-sdk/references/environment-variables.md](../../meeting-sdk/references/environment-variables.md)
- [../../oauth/references/environment-variables.md](../../oauth/references/environment-variables.md)
- [../../rest-api/references/environment-variables.md](../../rest-api/references/environment-variables.md)
- [../../rtms/references/environment-variables.md](../../rtms/references/environment-variables.md)
- [../../team-chat/references/environment-variables.md](../../team-chat/references/environment-variables.md)
- [../../ui-toolkit/references/environment-variables.md](../../ui-toolkit/references/environment-variables.md)
- [../../video-sdk/references/environment-variables.md](../../video-sdk/references/environment-variables.md)
- [../../webhooks/references/environment-variables.md](../../webhooks/references/environment-variables.md)
- [../../websockets/references/environment-variables.md](../../websockets/references/environment-variables.md)
- [../../contact-center/references/environment-variables.md](../../contact-center/references/environment-variables.md)
- [../../phone/references/environment-variables.md](../../phone/references/environment-variables.md)
- [../../probe-sdk/references/environment-variables.md](../../probe-sdk/references/environment-variables.md)

## Probe SDK note

- Probe SDK core diagnostics do not require Zoom OAuth or Marketplace credentials.
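
In practice, this means Probe SDK settings can be read without any `ZOOM_*` variable being set. Below is a minimal sketch in which the two asset URLs, the domain and the timeout are all optional, and the timeout is read as a whole number of milliseconds. `ProbeSettings`, `load_probe_settings`, and the sample values are hypothetical and are not part of the Probe SDK API.

```python
import os
from dataclasses import dataclass
from typing import Mapping, Optional


@dataclass(frozen=True)
class ProbeSettings:
    """Hypothetical container for the PROBE_* variables."""

    js_url: Optional[str]
    wasm_url: Optional[str]
    domain: Optional[str]
    connect_timeout_ms: Optional[int]


def load_probe_settings(env: Optional[Mapping[str, str]] = None) -> ProbeSettings:
    """Hypothetical helper: reads only PROBE_* keys, no OAuth credentials."""
    source = os.environ if env is None else env
    raw_timeout = source.get("PROBE_CONNECT_TIMEOUT_MS")
    return ProbeSettings(
        # Asset URLs are optional overrides; unset or empty becomes None.
        js_url=source.get("PROBE_JS_URL") or None,
        wasm_url=source.get("PROBE_WASM_URL") or None,
        # These two are also optional; unset or empty becomes None.
        domain=source.get("PROBE_DOMAIN") or None,
        # Environment values are strings, so convert the timeout to an int.
        connect_timeout_ms=int(raw_timeout) if raw_timeout else None,
    )


# Placeholder paths and timeout; no ZOOM_* keys are present.
settings = load_probe_settings({
    "PROBE_JS_URL": "/assets/example-probe.js",
    "PROBE_WASM_URL": "/assets/example-probe.wasm",
    "PROBE_CONNECT_TIMEOUT_MS": "5000",
})
print(settings.connect_timeout_ms)  # 5000
```

Keeping this loader separate from OAuth configuration means a diagnostics-only deployment does not fail on credentials it never uses.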
