# Interview Answer: Routing with zoom-general

Use `zoom-general` as the triage layer, then route implementation to specialized skills.

## Short answer

1. Use `zoom-general` to classify the query by product intent, platform, and integration pattern.
2. Route to the minimum set of specialized skills the query needs:
   - Auth/scopes -> `zoom-oauth`
   - API operations -> `zoom-rest-api`
   - Embedded meetings -> `zoom-meeting-sdk`
   - Custom video experiences -> `zoom-video-sdk`
   - Event delivery -> `zoom-webhooks` or `zoom-websockets`
   - Live media/transcripts -> `zoom-rtms`
3. Run the selected skills in this order: `zoom-general` -> auth -> core product -> events/media.
4. If the query is ambiguous, ask one disambiguation question before locking the skill chain.
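
Steps 2 through 4 can be sketched as a lookup plus an ordering pass. This is a minimal sketch, assuming step 1 has already reduced the query to a set of intent labels. The skill names come from the list above; the intent labels, the `Plan` and `route` names, the question wording, and the placement of `zoom-rest-api` in the core product stage are hypothetical.

```python
from dataclasses import dataclass, field
from typing import List, Optional, Set

# Stage order from step 3; `zoom-general` always runs before these.
AUTH, CORE, EVENTS_MEDIA = 1, 2, 3

# Hypothetical intent labels mapped to (stage, skill).
# Assumption: `zoom-rest-api` counts as a core product skill.
ROUTES = {
    "auth": (AUTH, "zoom-oauth"),
    "api": (CORE, "zoom-rest-api"),
    "embedded_meeting": (CORE, "zoom-meeting-sdk"),
    "custom_video": (CORE, "zoom-video-sdk"),
    "events_webhook": (EVENTS_MEDIA, "zoom-webhooks"),
    "events_websocket": (EVENTS_MEDIA, "zoom-websockets"),
    "live_media": (EVENTS_MEDIA, "zoom-rtms"),
}


@dataclass
class Plan:
    """Hypothetical result: either a locked chain or one question."""
    chain: List[str] = field(default_factory=list)
    question: Optional[str] = None


def route(intents: Set[str]) -> Plan:
    """Hypothetical router: order the needed skills or ask one question."""
    # A bare "events" label does not say which delivery skill applies.
    if "events" in intents:
        return Plan(question="Should events arrive by webhook or WebSocket?")
    # No labels, or labels without a route, also leave the chain unlocked.
    if not intents or not intents.issubset(ROUTES):
        return Plan(question="Which Zoom product are you integrating?")
    # Sorting (stage, skill) pairs yields auth -> core -> events/media.
    ordered = sorted(ROUTES[intent] for intent in intents)
    return Plan(chain=["zoom-general"] + [skill for _, skill in ordered])


print(route({"live_media", "api", "auth"}).chain)
# ['zoom-general', 'zoom-oauth', 'zoom-rest-api', 'zoom-rtms']
print(route({"auth", "events"}).question)
# Should events arrive by webhook or WebSocket?
```

Returning early on the first ambiguity keeps the router to a single question and leaves the chain empty until that question is answered.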

For the canonical guidance and handoff structure, see:
- [Query Routing Playbook](query-routing-playbook.md)

