# Known Limitations & Quirks

Common gotchas and limitations developers encounter with the Zoom APIs and SDKs.

## Recording Limitations

### Minimum Recording Duration

**Recordings shorter than roughly 3-5 seconds will NOT be saved.**

This applies to:
- Cloud recordings
- Local recordings via SDK

To capture very short sessions, keep the recording running for at least 5 seconds, the upper end of that range.
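
A minimal sketch of one way to enforce that floor is to delay the stop call until 5 seconds have elapsed. The helper names and the `stopRecording` callback are hypothetical; pass in whatever stop call your SDK provides.

```javascript
// Assumption: 5000 ms, the upper end of the 3-5 second range.
const MIN_RECORDING_MS = 5000;

// Milliseconds left before the recording is long enough to stop (never negative).
function msUntilSafeToStop(startedAtMs, nowMs = Date.now()) {
  return Math.max(0, MIN_RECORDING_MS - (nowMs - startedAtMs));
}

// `stopRecording` is a hypothetical callback wrapping your SDK's stop call.
async function stopAfterMinimum(startedAtMs, stopRecording) {
  const waitMs = msUntilSafeToStop(startedAtMs);
  if (waitMs > 0) {
    await new Promise((resolve) => setTimeout(resolve, waitMs));
  }
  return stopRecording();
}
```

Take `startedAtMs` when recording is confirmed as started, not when you request it, so startup latency does not eat into the 5 seconds.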

## API Limitations

### Rate Limits

See [Rate Limits](../../rest-api/references/rate-limits.md) for detailed information.

Key points:
- Create/update meeting endpoints are **Heavy** (stricter limits)
- Response headers show remaining quota
- Implement exponential backoff for 429 errors
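
A minimal sketch of exponential backoff with jitter for 429 responses. The `send` callback is hypothetical (any function returning a response with a numeric `status`), and the retry count and base delay are illustrative assumptions, not Zoom-recommended values.

```javascript
const defaultSleep = (ms) => new Promise((resolve) => setTimeout(resolve, ms));

// `send` is a hypothetical callback, e.g. () => fetch(url, options).
// Assumption: maxRetries and baseMs defaults are illustrative only.
async function sendWithBackoff(
  send,
  { maxRetries = 5, baseMs = 500, sleep = defaultSleep } = {}
) {
  for (let attempt = 0; ; attempt++) {
    const response = await send();

    // Return anything that is not a 429, or the last 429 once retries run out.
    if (response.status !== 429 || attempt >= maxRetries) {
      return response;
    }

    // Double the ceiling each attempt, then wait between half and all of it.
    const ceilingMs = baseMs * 2 ** attempt;
    await sleep(ceilingMs / 2 + Math.random() * (ceilingMs / 2));
  }
}
```

The jitter keeps concurrent clients from retrying in lockstep. Check the returned status, since the final response can still be a 429.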

### Error Code 0

**The enum value 0 often represents SUCCESS, not failure.**

Always check the SDK enum values:
```cpp
// Example: Meeting SDK
SDKERR_SUCCESS = 0  // This is success!
SDKERR_UNKNOWN = 1  // This is an error
```

Don't treat 0 as an error in your error handling; compare the result against the named success constant instead.
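
The mistake is easy to make in JavaScript, where 0 is falsy. A minimal sketch, assuming a numeric result code with the same success value as the enum; the helper names are hypothetical.

```javascript
// Assumption: mirrors the success value of the SDK enum.
const SDKERR_SUCCESS = 0;

// Buggy: 0 is falsy, so success is reported as a failure.
function failedByTruthiness(code) {
  return !code;
}

// Correct: anything other than the success constant is a failure.
function failed(code) {
  return code !== SDKERR_SUCCESS;
}

console.log(failedByTruthiness(SDKERR_SUCCESS)); // true (wrong)
console.log(failed(SDKERR_SUCCESS)); // false
```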

## Video SDK Web Limitations

### Video Rendering Performance

**Use ONE rendering control for all videos, not one per participant.**

Multiple rendering controls severely degrade performance. See [Video SDK Web](../../video-sdk/web/references/web.md#video-rendering-best-practices).
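
A minimal sketch of the single-control pattern: every participant's video goes into one shared container. It assumes `stream.attachVideo(userId, quality)` resolves to a DOM element (verify this against your SDK version) and that `container` is the one shared rendering element; `renderParticipants` is a hypothetical helper.

```javascript
// Assumption: stream.attachVideo(userId, quality) resolves to a DOM element.
// `container` is created once and reused for every participant.
async function renderParticipants(stream, container, userIds, quality) {
  for (const userId of userIds) {
    const videoElement = await stream.attachVideo(userId, quality);
    container.appendChild(videoElement);
  }
}
```

Look up the container once and pass it in, rather than creating a new one inside the loop.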

### SharedArrayBuffer

Some features require SharedArrayBuffer, which browsers enable only on cross-origin isolated pages. Serve the page with these response headers:
```
Cross-Origin-Opener-Policy: same-origin
Cross-Origin-Embedder-Policy: require-corp
```

As of v1.11.2, SharedArrayBuffer is optional for basic functionality.
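
A minimal sketch of sending both headers from a Node.js server, assuming you control the server that hosts the page. The `withIsolationHeaders` wrapper and the placeholder page are hypothetical.

```javascript
const { createServer } = require("node:http");

// Hypothetical wrapper: sets both headers, then delegates to the real handler.
function withIsolationHeaders(handler) {
  return (req, res) => {
    res.setHeader("Cross-Origin-Opener-Policy", "same-origin");
    res.setHeader("Cross-Origin-Embedder-Policy", "require-corp");
    handler(req, res);
  };
}

// Placeholder page; replace with your own app handler.
const server = createServer(
  withIsolationHeaders((req, res) => {
    res.setHeader("Content-Type", "text/html");
    res.end("<!doctype html><title>Video SDK app</title>");
  })
);
```

Start it with `server.listen(port)`, then check that `window.crossOriginIsolated` is `true` in the browser. The page must also be a secure context (HTTPS or localhost), and `require-corp` blocks cross-origin resources that do not opt in through CORS or `Cross-Origin-Resource-Policy`.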

## SDK Signature Limitations

### Minimum Token Validity

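Zoom may require `exp - iat >= 7200` (2 hours, since both claims are Unix timestamps in seconds). Confirm the current minimum in the authorization docs for your SDK.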

**Workaround:** Set `iat` in the past:
```javascript
const iat = Math.floor(Date.now() / 1000) - 7200; // 2 hours ago
const exp = Math.floor(Date.now() / 1000) + 10;   // 10 seconds from now
```

The token expires 10 seconds after it is issued, while `exp - iat` is 7210 seconds and satisfies the validity requirement.
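
A minimal sketch of signing a token with those timestamps, assuming an HS256 JWT. The function name is hypothetical, and the SDK-specific fields are left to the `claims` argument because they differ per SDK.

```javascript
const { createHmac } = require("node:crypto");

// Hypothetical helper. Assumption: the signature is an HS256 JWT.
// `claims` holds the fields your SDK requires; `secret` is your SDK secret.
function signShortLivedToken(claims, secret, nowSec = Math.floor(Date.now() / 1000)) {
  const encode = (obj) => Buffer.from(JSON.stringify(obj)).toString("base64url");

  const header = encode({ alg: "HS256", typ: "JWT" });
  // Backdate iat by 2 hours and expire 10 seconds from now.
  const payload = encode({ ...claims, iat: nowSec - 7200, exp: nowSec + 10 });

  const signature = createHmac("sha256", secret)
    .update(`${header}.${payload}`)
    .digest("base64url");

  return `${header}.${payload}.${signature}`;
}
```

Sign on the server so the secret never reaches the client.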

## SDK Download

### Marketplace Sign-in Required

Meeting SDK and Video SDK (except Web npm packages) must be downloaded from [Marketplace](https://marketplace.zoom.us/) after signing in.

They are not available on public package managers for native platforms.

## Platform-Specific

### iOS

- Requires camera/microphone entitlements
- Background audio requires special configuration

### Android

- Requires runtime permissions for camera/microphone (`CAMERA`, `RECORD_AUDIO`)
- ProGuard keep rules may be needed when code shrinking is enabled

### Linux

- Headless operation requires X virtual framebuffer (Xvfb) for some features
- Limited UI customization compared to other platforms
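
For headless hosts, a minimal sketch of a launcher that wraps your SDK binary in `xvfb-run` when no X display is set. It assumes `xvfb-run` is installed and on `PATH`; the helper names are hypothetical.

```javascript
const { spawn } = require("node:child_process");

// Hypothetical helper: run directly if DISPLAY is set, otherwise under Xvfb.
// Assumption: xvfb-run is installed; -a picks a free X server number.
function buildLaunchCommand(binary, args, env = process.env) {
  if (env.DISPLAY) {
    return { command: binary, commandArgs: args };
  }
  return { command: "xvfb-run", commandArgs: ["-a", binary, ...args] };
}

// Starts the process and forwards its stdio to the parent.
function launch(binary, args = []) {
  const { command, commandArgs } = buildLaunchCommand(binary, args);
  return spawn(command, commandArgs, { stdio: "inherit" });
}
```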

## Resources

- **Developer forum**: https://devforum.zoom.us/ (search for known issues)
- **Support**: https://devsupport.zoom.us/
