# Zoom App Marketplace

Navigate the Zoom Marketplace developer portal.

## Overview

The [Zoom App Marketplace](https://marketplace.zoom.us/) is where you create, configure, and publish Zoom apps.

## Getting Started

1. Go to [marketplace.zoom.us](https://marketplace.zoom.us/)
2. Sign in with your Zoom account
3. Click **Develop** → **Build App**
4. Choose an app type
5. Configure the app's settings

## Portal Sections

### Develop

- **Build App** - Create new apps
- **Manage** - Edit existing apps
- **Logs** - View API and webhook logs

### App Configuration

| Section | Purpose |
|---------|---------|
| **App Credentials** | View the SDK Key/Secret or Client ID/Secret |
| **Scopes** | Configure the OAuth permissions the app requests |
| **Feature** | Enable the Meeting SDK, Video SDK, and webhooks |
| **Activation** | Make the app installable |
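
Because the **Scopes** section determines what an access token may do, it can help to check granted scopes before calling an API. This is a minimal sketch, assuming the token response follows the OAuth 2.0 convention of a space-separated `scope` field. The `missing_scopes` helper and the scope names are hypothetical; use the names shown in your app's **Scopes** section.

```python
def missing_scopes(token_response: dict, required: set[str]) -> set[str]:
    """Hypothetical helper: return the required scopes the token was not granted."""
    # Assumption: "scope" is a space-separated string, as in OAuth 2.0 (RFC 6749).
    granted = set(token_response.get("scope", "").split())
    return required - granted


# Placeholder scope names, not necessarily real Zoom scopes.
example_response = {"access_token": "placeholder", "scope": "meeting:read user:read"}
gaps = missing_scopes(example_response, {"meeting:read", "meeting:write"})
if gaps:
    print("Scopes not granted to this token:", ", ".join(sorted(gaps)))
```

An empty result means the token carries every scope the call needs, assuming exact string matching between scope names.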

## SDK Downloads

**Important:** Sign in to the Marketplace to download the Meeting SDK and Video SDK. They are not available on public package managers, except for the Web SDKs, which are published on npm.

1. Go to your app's **Download** section
2. Select a platform (iOS, Android, Windows, macOS, or Linux)
3. Download the SDK package

## Credentials

### OAuth Apps

- **Client ID** - Public identifier for the app
- **Client Secret** - Confidential; store and use it server-side only
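
The split between the two values shows up in the standard OAuth 2.0 authorization code flow: the Client ID appears in a browser-visible URL, while the Client Secret is sent only from your server. This is a minimal sketch that builds both requests without sending them. The endpoint URLs are assumptions to confirm against the developer docs, and the function names, redirect URI, and credential values are hypothetical.

```python
import base64
from urllib.parse import urlencode
from urllib.request import Request

# Assumed endpoints; confirm them against the Zoom developer docs.
AUTHORIZE_URL = "https://zoom.us/oauth/authorize"
TOKEN_URL = "https://zoom.us/oauth/token"


def build_authorize_url(client_id: str, redirect_uri: str, state: str) -> str:
    """Hypothetical helper: URL for the user's browser (public Client ID only)."""
    query = urlencode({
        "response_type": "code",
        "client_id": client_id,
        "redirect_uri": redirect_uri,
        "state": state,  # random per-session value, checked on the redirect back
    })
    return f"{AUTHORIZE_URL}?{query}"


def build_token_request(client_id: str, client_secret: str,
                        code: str, redirect_uri: str) -> Request:
    """Hypothetical helper: server-side request exchanging a code for a token."""
    # Assumption: the client authenticates with HTTP Basic (client_id:client_secret).
    basic = base64.b64encode(f"{client_id}:{client_secret}".encode()).decode()
    body = urlencode({
        "grant_type": "authorization_code",
        "code": code,
        "redirect_uri": redirect_uri,
    }).encode()
    headers = {
        "Authorization": f"Basic {basic}",
        "Content-Type": "application/x-www-form-urlencoded",
    }
    return Request(TOKEN_URL, data=body, headers=headers, method="POST")


# Placeholder values for illustration only.
print(build_authorize_url("my-client-id", "https://example.com/callback", "xyz"))
```

Only `build_token_request` takes the secret, so only that function needs to stay on the server.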

### SDK Apps

- **SDK Key** - Included in the JWT payload
- **SDK Secret** - Signs the JWT; keep it confidential
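
To show where each value goes, here is a minimal sketch of an HS256 JWT built with the standard library: the SDK Key sits in the payload and the SDK Secret is the HMAC key. The HS256 algorithm, the `appKey` and `tokenExp` claim names, the two-hour lifetime, and the `sign_sdk_jwt` helper are assumptions. Check the docs for your SDK for the exact claims it requires.

```python
import base64
import hashlib
import hmac
import json
import time


def b64url(data: bytes) -> str:
    """Base64url-encode without padding, as JWT segments require."""
    return base64.urlsafe_b64encode(data).rstrip(b"=").decode("ascii")


def sign_sdk_jwt(sdk_key: str, sdk_secret: str, ttl_seconds: int = 7200) -> str:
    """Hypothetical helper: return a compact header.payload.signature token."""
    now = int(time.time())
    header = {"alg": "HS256", "typ": "JWT"}  # assumption: HS256 is accepted
    # Assumed claim names; the required set depends on the SDK.
    payload = {
        "appKey": sdk_key,
        "iat": now,
        "exp": now + ttl_seconds,
        "tokenExp": now + ttl_seconds,
    }
    signing_input = ".".join(
        b64url(json.dumps(part, separators=(",", ":")).encode())
        for part in (header, payload)
    )
    # The secret is only the HMAC key; it never appears inside the token.
    signature = hmac.new(
        sdk_secret.encode(), signing_input.encode(), hashlib.sha256
    ).digest()
    return f"{signing_input}.{b64url(signature)}"


# Placeholder credentials for illustration only.
token = sign_sdk_jwt("my-sdk-key", "my-sdk-secret")
```

The payload is encoded rather than encrypted, so anyone holding the token can read the SDK Key. Anyone holding the SDK Secret can mint valid tokens, so it is safest to sign on a server and hand only the finished token to the client.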

## Publishing

To publish an app to the Marketplace:

1. Complete the app configuration
2. Submit the app for review
3. Address any review feedback
4. Receive approval
5. Go live

## Resources

- **Marketplace**: https://marketplace.zoom.us/
- **Developer docs**: https://developers.zoom.us/
