# Meeting + Webhooks + OAuth Refresh Orchestration

This guide describes one design that handles three concerns together:
1. creating a meeting,
2. processing webhook updates,
3. refreshing OAuth tokens safely.

## Direct Answer

Use this skill chain:

1. `zoom-general` to classify the request
2. `zoom-oauth` for token brokerage and refresh control
3. `zoom-rest-api` to create the meeting
4. `zoom-webhooks` to receive real-time updates

Minimal flow:

```text
client request
  -> TokenBroker.getToken()
  -> POST /v2/users/{userId}/meetings
  -> persist meeting + idempotency key
  -> Zoom sends webhooks to your ingress
  -> verify signature
  -> enqueue event
  -> projection worker updates meeting state
```
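
The "persist meeting + idempotency key" step keeps a retried client request from creating a second meeting. A minimal sketch, assuming your app owns the key (nothing here sends it to Zoom); `createMeetingOnce`, `StoredMeeting`, and the in-memory `Map` are hypothetical stand-ins for your own service and database:

```ts
// Hypothetical record shape; adapt it to your schema.
export type StoredMeeting = { idempotencyKey: string; meetingId: string };

// Hypothetical helper. The Map stands in for a table with a unique index on the key.
export function createMeetingOnce(
  idempotencyKey: string,
  store: Map<string, Promise<StoredMeeting>>,
  create: () => Promise<{ id: number | string }>,
): Promise<StoredMeeting> {
  // A repeated key gets the earlier (possibly still pending) result.
  const existing = store.get(idempotencyKey);
  if (existing) return existing;

  const pending = create().then(
    (meeting) => ({ idempotencyKey, meetingId: String(meeting.id) }),
    (err) => {
      // Release the key so the client can retry after a failed create.
      store.delete(idempotencyKey);
      throw err;
    },
  );

  // Reserve the key before the create call settles, so concurrent retries share it.
  store.set(idempotencyKey, pending);
  return pending;
}
```

This sketch releases the key on any failure. After a timeout the meeting may already exist on the Zoom side, so a production version should check before creating again.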

Webhook subscription note:
- the webhook receiver lives in your app code
- the Zoom event subscription itself is configured on the Marketplace app
- do not model enabling a subscription as a per-request API call unless Zoom exposes a product-specific admin API for that exact surface

## Component Design

- `TokenBroker`: caches the access token centrally and allows only one refresh at a time.
- `MeetingService`: makes REST calls with tokens obtained from the broker.
- `WebhookIngress`: verifies signatures, answers URL validation, and enqueues events.
- `ProjectionWorker`: reads queued events and applies them to meeting state.
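
The queue is the boundary between `WebhookIngress` and `ProjectionWorker`. A minimal sketch of that boundary, assuming a peek/ack style queue; `QueuedEvent`, `InMemoryQueue`, and `drain` are hypothetical names, and a real deployment needs a durable queue instead of an array:

```ts
// Hypothetical event envelope; keep whichever fields your worker needs.
export type QueuedEvent = { event: string; payload?: unknown };

// Hypothetical stand-in for a durable queue. Contents are lost on restart.
export class InMemoryQueue {
  private items: QueuedEvent[] = [];

  // Called by the ingress after the signature check passes.
  async enqueue(e: QueuedEvent): Promise<void> {
    this.items.push(e);
  }

  // Returns the oldest event without removing it.
  async peek(): Promise<QueuedEvent | undefined> {
    return this.items[0];
  }

  // Removes the oldest event once it has been processed.
  async ack(): Promise<void> {
    this.items.shift();
  }
}

// Hypothetical worker loop: applies queued events in order and returns the count.
export async function drain(
  queue: InMemoryQueue,
  apply: (e: QueuedEvent) => Promise<void>,
): Promise<number> {
  let applied = 0;
  for (let e = await queue.peek(); e !== undefined; e = await queue.peek()) {
    await apply(e); // if this throws, the event stays queued for the next run
    await queue.ack();
    applied += 1;
  }
  return applied;
}
```

Acknowledging after `apply` gives at-least-once processing, which is why the worker must tolerate duplicates.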

## Token Broker with Refresh Lock (TypeScript)

```ts
type TokenState = { accessToken: string; expiresAt: number; refreshing?: Promise<string> };

export class TokenBroker {
  private state: TokenState = { accessToken: '', expiresAt: 0 };

  constructor(
    private accountId: string,
    private clientId: string,
    private clientSecret: string,
  ) {}

  async getToken(): Promise<string> {
    const now = Date.now();
    if (this.state.accessToken && now < this.state.expiresAt - 60_000) {
      return this.state.accessToken;
    }

    if (!this.state.refreshing) {
      this.state.refreshing = this.refresh();
      this.state.refreshing.finally(() => { this.state.refreshing = undefined; });
    }

    return this.state.refreshing;
  }

  invalidate() {
    this.state.accessToken = '';
    this.state.expiresAt = 0;
  }

  async forceRefresh(): Promise<string> {
    this.invalidate();
    return this.getToken();
  }

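  // Server-to-Server OAuth issues no refresh token, so "refresh" means requesting a new access token.
  private async refresh(): Promise<string> {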
    const q = new URLSearchParams({ grant_type: 'account_credentials', account_id: this.accountId });
    const basic = Buffer.from(`${this.clientId}:${this.clientSecret}`).toString('base64');

    const res = await fetch(`https://zoom.us/oauth/token?${q.toString()}`, {
      method: 'POST',
      headers: { Authorization: `Basic ${basic}` },
    });

    if (!res.ok) throw new Error(`token_refresh_failed:${res.status}`);
    const data = await res.json() as { access_token: string; expires_in: number };

    this.state.accessToken = data.access_token;
    this.state.expiresAt = Date.now() + data.expires_in * 1000;
    return this.state.accessToken;
  }
}
```
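
The refresh lock is an instance of the single-flight pattern, which is easier to test apart from the HTTP call. A minimal sketch, where `singleFlight` is a hypothetical helper name:

```ts
// Hypothetical helper: wraps a task so overlapping calls share one execution.
export function singleFlight<T>(task: () => Promise<T>): () => Promise<T> {
  let inFlight: Promise<T> | undefined;

  return () => {
    if (!inFlight) {
      // Clear the slot on success or failure so the next call starts a new run.
      inFlight = task().finally(() => {
        inFlight = undefined;
      });
    }
    return inFlight;
  };
}
```

A lock held in memory only covers one process. With several instances, each one refreshes on its own unless the token cache and lock move to a shared store.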

## Meeting Service with 401 Retry-once

```ts
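import type { TokenBroker } from './token-broker'; // hypothetical path to the TokenBroker module

export async function createMeeting(tokenBroker: TokenBroker, userId: string, payload: object) {
  // Reads the token on every attempt so the retry picks up a refreshed one.
  async function call(): Promise<Response> {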
    const token = await tokenBroker.getToken();
    return fetch(`https://api.zoom.us/v2/users/${encodeURIComponent(userId)}/meetings`, {
      method: 'POST',
      headers: {
        Authorization: `Bearer ${token}`,
        'Content-Type': 'application/json',
      },
      body: JSON.stringify(payload),
    });
  }

  let res = await call();
  if (res.status === 401) {
    await tokenBroker.forceRefresh();
    res = await call(); // retry once with fresh token
  }

  if (!res.ok) throw new Error(`create_meeting_failed:${res.status}`);
  return res.json();
}
```
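
When several requests hit a 401 with the same token, a late `forceRefresh()` can discard a token that another request just obtained. A minimal sketch of a reusable retry-once wrapper that guards against this; `TokenSource` and `withAuthRetry` are hypothetical names, and `TokenBroker` already has the two methods the interface asks for:

```ts
// Hypothetical interface covering the two broker methods used here.
export interface TokenSource {
  getToken(): Promise<string>;
  forceRefresh(): Promise<string>;
}

// Hypothetical helper: runs the call, then retries exactly once on a 401.
export async function withAuthRetry<R extends { status: number }>(
  broker: TokenSource,
  call: (token: string) => Promise<R>,
): Promise<R> {
  const used = await broker.getToken();
  const first = await call(used);
  if (first.status !== 401) return first;

  // Force a refresh only if the broker still holds the token that was rejected.
  const current = await broker.getToken();
  const fresh = current === used ? await broker.forceRefresh() : current;

  // A second 401 is returned to the caller rather than retried again.
  return call(fresh);
}
```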

## Webhook Ingress Skeleton

```ts
import crypto from 'crypto';
import type { Request, Response } from 'express';

export function verifyZoomSignature(req: Request, secret: string): boolean {
  const ts = String(req.headers['x-zm-request-timestamp'] || '');
  const sig = String(req.headers['x-zm-signature'] || '');
  const rawBody = (req as any).rawBody || JSON.stringify(req.body);
  const msg = `v0:${ts}:${rawBody}`;
  const expected = `v0=${crypto.createHmac('sha256', secret).update(msg).digest('hex')}`;
  return sig === expected;
}

export async function handleWebhook(req: Request, res: Response, secret: string, enqueue: (e: any) => Promise<void>) {
  if (req.body?.event === 'endpoint.url_validation') {
    const plainToken = req.body.payload?.plainToken;
    const encryptedToken = crypto.createHmac('sha256', secret).update(plainToken).digest('hex');
    return res.json({ plainToken, encryptedToken });
  }

  if (!verifyZoomSignature(req, secret)) {
    return res.status(401).send('invalid_signature');
  }

  await enqueue(req.body); // durable queue write
  return res.status(200).send('ok');
}
```
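
To exercise the ingress locally, a test can sign its own fixture with the same `v0:{timestamp}:{body}` message format. A minimal sketch, where `signFixture` is a hypothetical test helper and the secret and timestamp are values you supply:

```ts
import { createHmac } from 'node:crypto';

// Hypothetical test helper: builds the headers that verifyZoomSignature reads.
export function signFixture(
  secret: string,
  rawBody: string,
  timestamp: string,
): Record<string, string> {
  const message = `v0:${timestamp}:${rawBody}`;
  const digest = createHmac('sha256', secret).update(message).digest('hex');

  return {
    'content-type': 'application/json',
    'x-zm-request-timestamp': timestamp,
    'x-zm-signature': `v0=${digest}`,
  };
}
```

Send the exact `rawBody` string that was signed. Changing whitespace or key order changes the digest, and the ingress should answer `invalid_signature`.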

## Event Processing Rules

- Apply idempotency key to avoid duplicate state updates.
- Accept out-of-order events; keep `last_event_ts` and reject stale writes when necessary.
- Add reconciliation worker that polls REST meeting status if webhook lag or failures are detected.
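
The three rules can be sketched in one projection class. This assumes events are already normalized to an event name, a millisecond timestamp, and a meeting ID; `MeetingEvent`, `Projection`, the key format, and `maxLagMs` are hypothetical choices, and the in-memory collections stand in for durable storage:

```ts
// Hypothetical normalized event; event_ts is assumed to be in milliseconds.
export type MeetingEvent = { event: string; event_ts: number; meetingId: string };
export type MeetingState = { lastEvent: string; last_event_ts: number };
export type ApplyResult = 'applied' | 'duplicate' | 'stale';

// Hypothetical projection; the Map and Set stand in for database tables.
export class Projection {
  readonly meetings = new Map<string, MeetingState>();
  private readonly seen = new Set<string>();

  apply(e: MeetingEvent): ApplyResult {
    // Rule 1: skip events whose key was already processed (key format is an assumption).
    const key = `${e.meetingId}:${e.event}:${e.event_ts}`;
    if (this.seen.has(key)) return 'duplicate';
    this.seen.add(key);

    // Rule 2: an event older than the stored state must not overwrite it.
    const current = this.meetings.get(e.meetingId);
    if (current && e.event_ts < current.last_event_ts) return 'stale';

    this.meetings.set(e.meetingId, { lastEvent: e.event, last_event_ts: e.event_ts });
    return 'applied';
  }

  // Rule 3: list meetings that have not ended and have been quiet for longer than maxLagMs.
  reconciliationCandidates(nowMs: number, maxLagMs: number): string[] {
    const ids: string[] = [];
    this.meetings.forEach((state, id) => {
      if (state.lastEvent !== 'meeting.ended' && nowMs - state.last_event_ts > maxLagMs) {
        ids.push(id);
      }
    });
    return ids;
  }
}
```

If `meeting.ended` arrives before `meeting.started`, the later delivery returns `'stale'` and the meeting stays ended. Per-participant events need a participant identifier in the key, or two events with the same timestamp collapse into one.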

## Runtime Setup Notes

- When creating meetings with Server-to-Server OAuth, pass an explicit host `userId` or email instead of relying on `me`.
- In Express, capture the raw request body with the `verify` callback of `express.json({ verify })` and use those bytes for signature verification.
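
Both notes reduce to small helpers. A minimal sketch, assuming UTF-8 request bodies; `captureRawBody` and `requireHostId` are hypothetical names, and `rawBody` is the property that `verifyZoomSignature` reads:

```ts
import { Buffer } from 'node:buffer';

// Hypothetical `verify` callback: stores the unparsed body on the request (UTF-8 assumed).
export function captureRawBody(req: object, _res: unknown, buf: Buffer): void {
  (req as { rawBody?: string }).rawBody = buf.toString('utf8');
}

// Hypothetical guard: rejects an empty host or the `me` alias before the REST call.
export function requireHostId(userId: string): string {
  const host = userId.trim();
  if (host === '' || host.toLowerCase() === 'me') {
    throw new Error('explicit_host_required');
  }
  return host;
}
```

Register the callback with `app.use(express.json({ verify: captureRawBody }))` before the webhook route, and pass `requireHostId(userId)` to `createMeeting`.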
