# Query Routing Playbook (zoom-general)

Use `zoom-general` as the routing/orchestration layer.  
Do not implement product-specific logic in `zoom-general` if a specialized skill exists.

## Goal

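Convert a complex developer query into:
- `selected_skills`: the skills the query requires
- `execution_order`: the order in which to apply those skills
- `assumptions`: requirements inferred from the query rather than stated in it
- `next_actions`: the concrete steps to take after routing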
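
One way to keep these four outputs together is a small record that serializes to JSON. This is a minimal sketch; the `RoutingDecision` class and its `to_json` method are hypothetical names, and only the four field names come from this playbook.

```python
import json
from dataclasses import asdict, dataclass, field


@dataclass
class RoutingDecision:
    """Hypothetical container for the four routing outputs."""

    selected_skills: list[str] = field(default_factory=list)
    execution_order: list[str] = field(default_factory=list)
    assumptions: list[str] = field(default_factory=list)
    next_actions: list[str] = field(default_factory=list)

    def to_json(self) -> str:
        # Unset fields are still emitted, as empty lists.
        return json.dumps(asdict(self), indent=2)


decision = RoutingDecision(
    selected_skills=["zoom-general", "zoom-oauth"],
    execution_order=["zoom-general", "zoom-oauth"],
    next_actions=["confirm OAuth scopes"],
)
print(decision.to_json())
```

Emitting empty lists instead of omitting keys lets the receiving skill rely on all four fields being present.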

## Routing rules

| Query signal | Route to skill | Why |
|---|---|---|
| OAuth, scopes, Server-to-Server (S2S) auth, token strategy | `zoom-oauth` | Authentication and authorization design |
| API operations on meetings, users, recordings, or reports | `zoom-rest-api` | Server-side Zoom resource management |
| Embed full Zoom meetings/webinars | `zoom-meeting-sdk` | Meeting runtime integration |
| Build custom video session experience | `zoom-video-sdk` | Custom media UX runtime |
| Receive event callbacks via HTTP | `zoom-webhooks` | Event lifecycle notifications |
| Receive events over a lower-latency stream | `zoom-websockets` | Persistent real-time event transport |
| Live audio/video/transcript stream ingestion | `zoom-rtms` | Real-time media and transcript pipeline |
| App runs inside Zoom client | `zoom-apps-sdk` | In-client app model and APIs |
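
The table can be approximated as a lookup from query wording to skill. This is a minimal sketch using plain keyword matching; the regex patterns and the `match_skills` helper are assumptions for illustration, not part of any Zoom skill.

```python
import re

# Assumed keyword patterns, one per table row; tune them for real queries.
SIGNALS = {
    "zoom-oauth": r"\b(oauth|scopes?|s2s|tokens?)\b",
    "zoom-rest-api": r"\b(recordings?|reports?|users?|(create|list|update|delete)s? meetings?)\b",
    "zoom-meeting-sdk": r"\b(embed\w*|joins? meetings?|webinars?)\b",
    "zoom-video-sdk": r"\bcustom video\b",
    "zoom-webhooks": r"\b(webhooks?|callbacks?|lifecycle events?)\b",
    "zoom-websockets": r"\b(websockets?|low(er)?-latency)\b",
    "zoom-rtms": r"\b(transcripts?|live (audio|video)|media stream)\b",
    "zoom-apps-sdk": r"\b(inside (the )?zoom client|in-client)\b",
}


def match_skills(query: str) -> list[str]:
    """Hypothetical helper: return every skill whose pattern appears in the query."""
    return [
        skill
        for skill, pattern in SIGNALS.items()
        if re.search(pattern, query, re.IGNORECASE)
    ]


print(match_skills("Embed meetings and receive webhooks"))
# ['zoom-meeting-sdk', 'zoom-webhooks']
```

Keyword matching yields candidates only. It misses implied needs (a query can require `zoom-oauth` without mentioning tokens), so the result still has to be reviewed before routing.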

## Sequencing

1. Start with `zoom-general` (triage and architecture).
2. Add `zoom-oauth` if any protected resource access is required.
3. Select one primary runtime/API skill (`zoom-meeting-sdk`, `zoom-video-sdk`, or `zoom-rest-api`).
4. Add event/media skills (`zoom-webhooks`, `zoom-websockets`, `zoom-rtms`) based on requirements.
5. Keep the chain minimal; do not add extra skills without explicit need.
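
The steps above can be sketched as a function that orders an already-chosen set of skills. `build_chain` and `needs_auth` are hypothetical names. The sketch lets `zoom-rest-api` precede a runtime SDK, as in the example route at the end of this playbook.

```python
RUNTIME_SKILLS = ("zoom-meeting-sdk", "zoom-video-sdk")
EVENT_SKILLS = ("zoom-webhooks", "zoom-websockets", "zoom-rtms")


def build_chain(required: set[str], needs_auth: bool) -> list[str]:
    """Hypothetical helper: order the required skills for execution."""
    chain = ["zoom-general"]  # Step 1: triage always comes first.

    if needs_auth or "zoom-oauth" in required:  # Step 2: protected resources.
        chain.append("zoom-oauth")

    # Step 3: allow at most one runtime SDK, with the REST API placed before it.
    runtimes = [skill for skill in RUNTIME_SKILLS if skill in required]
    if len(runtimes) > 1:
        raise ValueError(f"pick one runtime skill, got {runtimes}")
    if "zoom-rest-api" in required:
        chain.append("zoom-rest-api")
    chain.extend(runtimes)

    # Steps 4 and 5: append only the event/media skills that were requested.
    chain.extend(skill for skill in EVENT_SKILLS if skill in required)
    return chain


print(build_chain({"zoom-webhooks", "zoom-meeting-sdk"}, needs_auth=True))
# ['zoom-general', 'zoom-oauth', 'zoom-meeting-sdk', 'zoom-webhooks']
```

Raising on two runtime SDKs surfaces the conflict instead of silently picking one.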

## Handoff contract

```json
{
  "selected_skills": [
    "zoom-general",
    "zoom-oauth",
    "zoom-meeting-sdk",
    "zoom-webhooks"
  ],
  "execution_order": [
    "zoom-general",
    "zoom-oauth",
    "zoom-meeting-sdk",
    "zoom-webhooks"
  ],
  "assumptions": [
    "embedded meeting experience required",
    "server-side event endpoint available"
  ],
  "next_actions": [
    "confirm OAuth scopes",
    "implement auth/token flow",
    "implement runtime integration",
    "implement event consumer and verification"
  ]
}
```
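
A receiving skill may want to check a handoff before acting on it. This minimal sketch uses a hypothetical `validate_handoff` helper and assumes two rules inferred from the example contract: every field is a list of strings, and `execution_order` is a reordering of `selected_skills` that starts with `zoom-general`.

```python
import json

FIELDS = ("selected_skills", "execution_order", "assumptions", "next_actions")


def validate_handoff(raw: str) -> list[str]:
    """Hypothetical helper: return a list of problems (empty means valid)."""
    data = json.loads(raw)
    if not isinstance(data, dict):
        return ["handoff must be a JSON object"]

    # Assumed rule: each of the four fields is a list of strings.
    errors = [
        f"{name} must be a list of strings"
        for name in FIELDS
        if not isinstance(data.get(name), list)
        or not all(isinstance(item, str) for item in data[name])
    ]
    if errors:
        return errors  # The checks below need well-typed fields.

    # Assumed rule: the order covers exactly the selected skills.
    if sorted(data["selected_skills"]) != sorted(data["execution_order"]):
        errors.append("execution_order must contain exactly the selected skills")
    if data["execution_order"][:1] != ["zoom-general"]:
        errors.append("execution_order must start with zoom-general")
    return errors


sample = json.dumps({
    "selected_skills": ["zoom-general", "zoom-oauth"],
    "execution_order": ["zoom-general", "zoom-oauth"],
    "assumptions": [],
    "next_actions": ["confirm OAuth scopes"],
})
print(validate_handoff(sample))
# []
```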

## Ambiguity handling

If routing confidence is low, ask one focused question before finalizing the route, for example:
- “Do you need embedded Zoom meetings, or a fully custom video session UI?”
- “Is webhook latency acceptable, or do you require persistent low-latency events?”
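
Each question separates a pair of competing skills. The sketch below assumes "low confidence" means both skills of a pair are still candidates; `clarifying_question` is a hypothetical helper.

```python
from typing import Optional

# Assumption: a query is ambiguous when both skills in a pair are candidates.
AMBIGUITIES = [
    (
        {"zoom-meeting-sdk", "zoom-video-sdk"},
        "Do you need embedded Zoom meetings, or a fully custom video session UI?",
    ),
    (
        {"zoom-webhooks", "zoom-websockets"},
        "Is webhook latency acceptable, or do you require persistent low-latency events?",
    ),
]


def clarifying_question(candidates: set[str]) -> Optional[str]:
    """Hypothetical helper: return the first applicable question, or None."""
    for pair, question in AMBIGUITIES:
        if pair <= candidates:  # Both competing skills are present.
            return question
    return None


print(clarifying_question({"zoom-webhooks", "zoom-websockets"}))
```

Returning on the first match keeps it to one question; listing the runtime pair first means that choice is settled before the event transport.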

## Example route

Query: “Build a Linux bot that joins meetings, auto-creates meetings, streams transcript, and tracks lifecycle events.”

Recommended chain:
- `zoom-general`
- `zoom-oauth`
- `zoom-rest-api`
- `zoom-meeting-sdk`
- `zoom-rtms`
- `zoom-webhooks`

Why:
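- `zoom-general` for triage and architecture
- `zoom-oauth` because creating meetings requires protected resource access
- `zoom-rest-api` for meeting provisioning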
- `zoom-meeting-sdk` for runtime join/control
- `zoom-rtms` for live transcript/media stream
- `zoom-webhooks` for lifecycle notifications
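
As a sketch, this route can be written out in the handoff contract format. The chain comes from the recommendation above; the `assumptions` and `next_actions` strings are illustrative assumptions for this query, not prescribed values.

```python
import json

# Recommended chain, paired with an assumed follow-up action (None means no action).
ROUTE = [
    ("zoom-general", None),
    ("zoom-oauth", "confirm OAuth scopes and implement auth/token flow"),
    ("zoom-rest-api", "implement meeting provisioning"),
    ("zoom-meeting-sdk", "implement runtime join/control"),
    ("zoom-rtms", "implement transcript/media stream consumer"),
    ("zoom-webhooks", "implement event consumer and verification"),
]

chain = [skill for skill, _ in ROUTE]
handoff = {
    "selected_skills": chain,
    "execution_order": chain,
    # Illustrative assumptions; confirm them with the developer.
    "assumptions": [
        "bot runs on Linux",
        "server-side event endpoint available",
    ],
    "next_actions": [action for _, action in ROUTE if action is not None],
}
print(json.dumps(handoff, indent=2))
```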

