# Routing Implementation (zoom-general)

This reference provides a concrete implementation model for routing a complex developer query from `zoom-general` to specialized skills.

## Runtime Assumptions

- Runtime: Node.js 18+.
- Language: TypeScript 5+.
- Input: free-form developer prompt.
- Output: deterministic handoff contract with primary skill, chained skills, rationale, and follow-up questions (if required).

## TypeScript Router Example

```ts
/**
 * Identifier of a skill the router can name, either as the primary skill or
 * as a chained skill. `zoom-general` is the fallback primary when no routing
 * rule matches.
 */
export type SkillId =
  | 'zoom-general'
  | 'zoom-rest-api'
  | 'zoom-mcp'
  | 'zoom-mcp/whiteboard'
  | 'zoom-webhooks'
  | 'zoom-websockets'
  | 'zoom-meeting-sdk'
  | 'zoom-meeting-sdk-web'
  | 'zoom-meeting-sdk-web-component-view'
  | 'zoom-video-sdk'
  | 'zoom-video-sdk-web'
  | 'zoom-apps-sdk'
  | 'zoom-rtms'
  | 'zoom-team-chat'
  | 'contact-center'
  | 'virtual-agent'
  | 'phone'
  | 'rivet-sdk'
  | 'probe-sdk'
  | 'zoom-ui-toolkit'
  | 'zoom-cobrowse-sdk'
  | 'zoom-oauth';

/** Handoff contract returned by `routeComplexQuery`. */
export interface RouteDecision {
  /** The single skill selected to handle the query. */
  primarySkill: SkillId;
  /** Supporting skills, de-duplicated and never including `primarySkill`. */
  chainedSkills: SkillId[];
  /** Heuristic score derived from how many signals were detected. */
  confidence: number;
  /** `key=value` strings recording the primary skill, signals, and chain. */
  rationale: string[];
  /** Follow-up questions for the user; empty when none are required. */
  needsClarification: string[];
  /** Non-fatal notes about conflicting or mixed intents. */
  warnings: string[];
}

/**
 * Intent flags produced by `detectSignals`. Each flag is computed
 * independently from its own keyword list, so several can be true at once.
 */
interface Signals {
  meetingEmbed: boolean;
  meetingCustomUi: boolean;
  customVideo: boolean;
  restApi: boolean;
  mcp: boolean;
  whiteboardMcp: boolean;
  webhooks: boolean;
  websockets: boolean;
  zoomApps: boolean;
  oauth: boolean;
  rtms: boolean;
  teamChat: boolean;
  contactCenter: boolean;
  virtualAgent: boolean;
  phone: boolean;
  rivet: boolean;
  /** Routes to `probe-sdk`. */
  preflight: boolean;
  uiToolkit: boolean;
  cobrowse: boolean;
}

const hasAny = (q: string, words: string[]): boolean => words.some((w) => q.includes(w));

export function detectSignals(rawQuery: string): Signals {
  const q = rawQuery.toLowerCase();
  return {
    meetingEmbed: hasAny(q, ['meeting sdk', 'embed meeting', 'join meeting ui', 'client view', 'component view']),
    meetingCustomUi: hasAny(q, [
      'custom meeting ui',
      'custom zoom meeting ui',
      'custom meeting video ui',
      'custom video ui for meeting',
      'zoommtgembedded',
      'zoomapproot',
      'embeddable meeting ui',
      'component view',
    ]),
    customVideo: hasAny(q, ['video sdk', 'custom video', 'attachvideo', 'peer-video-state-change']),
    restApi: hasAny(q, ['rest api', 'api create meeting', 'api list meetings', '/v2/', 'list users', 's2s oauth', 'meeting endpoint']),
    mcp: hasAny(q, ['zoom mcp', 'mcp server', 'agentic retrieval', 'tools/list', 'tools/call', 'semantic meeting search']),
    whiteboardMcp: hasAny(q, ['whiteboard mcp', 'zoom whiteboard mcp', 'list whiteboards', 'get a whiteboard', 'wb/db', 'whiteboard_id']),
    webhooks: hasAny(q, ['webhook', 'x-zm-signature', 'event subscription', 'crc']),
    websockets: hasAny(q, ['websocket', 'real-time events', 'persistent connection']),
    zoomApps: hasAny(q, ['zoom apps sdk', 'in-client app', 'layers api', 'collaborate mode']),
    oauth: hasAny(q, ['oauth', 'pkce', 'authorization code', 'account_credentials', 'token refresh']),
    rtms: hasAny(q, ['rtms', 'real-time media streams', 'live transcript stream', 'audio stream']),
    teamChat: hasAny(q, ['team chat', 'chatbot', 'chat card', 'chat message']),
    contactCenter: hasAny(q, ['contact center', 'engagement context', 'contact center smart embed', 'zcc']),
    virtualAgent: hasAny(q, ['virtual agent', 'zva', 'knowledge base sync', 'virtual assistant sdk']),
    phone: hasAny(q, ['zoom phone', 'phone smart embed', 'phone api', 'click to dial']),
    rivet: hasAny(q, ['rivet', 'zoom rivet']),
    preflight: hasAny(q, ['probe sdk', 'preflight', 'diagnostics', 'network readiness']),
    uiToolkit: hasAny(q, ['ui toolkit', 'prebuilt video ui']),
    cobrowse: hasAny(q, ['cobrowse', 'co-browse', 'shared browsing']),
  };
}

function pickPrimarySkill(s: Signals): SkillId {
  // Hard guardrails: SDK embed/custom-video requests should not fall back to REST.
  if (s.meetingCustomUi) return 'zoom-meeting-sdk-web-component-view';
  if (s.meetingEmbed && !s.customVideo) return 'zoom-meeting-sdk-web';
  if (s.meetingEmbed) return 'zoom-meeting-sdk';
  if (s.customVideo && !s.meetingEmbed) return 'zoom-video-sdk-web';
  if (s.customVideo) return 'zoom-video-sdk';

  if (s.virtualAgent) return 'virtual-agent';
  if (s.contactCenter) return 'contact-center';
  if (s.zoomApps) return 'zoom-apps-sdk';
  if (s.rtms) return 'zoom-rtms';
  if (s.teamChat) return 'zoom-team-chat';
  if (s.phone) return 'phone';
  if (s.cobrowse) return 'zoom-cobrowse-sdk';
  if (s.uiToolkit) return 'zoom-ui-toolkit';
  if (s.preflight) return 'probe-sdk';
  if (s.websockets) return 'zoom-websockets';
  if (s.webhooks) return 'zoom-webhooks';
  if (s.whiteboardMcp) return 'zoom-mcp/whiteboard';
  if (s.mcp) return 'zoom-mcp';
  if (s.restApi) return 'zoom-rest-api';
  if (s.oauth) return 'zoom-oauth';

  return 'zoom-general';
}

function buildChain(primary: SkillId, s: Signals): SkillId[] {
  const chain = new Set<SkillId>();

  if (primary === 'zoom-meeting-sdk-web-component-view') chain.add('zoom-meeting-sdk-web');

  // Auth chaining.
  if (s.oauth || s.restApi || s.mcp || s.webhooks || s.websockets || s.phone || s.teamChat || s.virtualAgent) {
    chain.add('zoom-oauth');
  }

  // Optional server framework.
  if (s.rivet) chain.add('rivet-sdk');

  // Cross-surface chaining.
  if (primary === 'contact-center' && s.virtualAgent) chain.add('virtual-agent');
  if (primary === 'virtual-agent' && s.contactCenter) chain.add('contact-center');

  // Event channels often pair with REST resource management.
  if (s.webhooks || s.websockets) chain.add('zoom-rest-api');
  if (s.mcp && s.restApi) {
    chain.add('zoom-rest-api');
    chain.add('zoom-mcp');
  }

  // Avoid redundant primary in chain.
  chain.delete(primary);

  return [...chain];
}

function validateDecision(primary: SkillId, s: Signals): string[] {
  const warnings: string[] = [];

  if (s.meetingEmbed && !['zoom-meeting-sdk', 'zoom-meeting-sdk-web', 'zoom-meeting-sdk-web-component-view'].includes(primary)) {
    warnings.push('meeting embed intent detected but primary skill is not zoom-meeting-sdk');
  }
  if (s.meetingCustomUi && primary !== 'zoom-meeting-sdk-web-component-view') {
    warnings.push('custom meeting UI intent detected but primary skill is not zoom-meeting-sdk-web-component-view');
  }
  if (s.customVideo && !['zoom-video-sdk', 'zoom-video-sdk-web'].includes(primary)) {
    warnings.push('custom video intent detected but primary skill is not zoom-video-sdk');
  }
  if (s.meetingCustomUi && s.customVideo) {
    warnings.push('meeting UI intent and custom video intent both detected; prefer Meeting SDK Component View unless the user explicitly wants a non-meeting session');
  }
  if (s.restApi && (s.meetingEmbed || s.customVideo)) {
    warnings.push('mixed SDK + REST intent; keep SDK as primary and use REST only for resource workflows');
  }

  return warnings;
}

/**
 * Maps the number of active signals to a fixed confidence score:
 * 4+ -> 0.9, 2-3 -> 0.78, 1 -> 0.65, 0 -> 0.5.
 *
 * @param s - Detected intent flags.
 * @returns The confidence score for the matching tier.
 */
function confidenceFromSignals(s: Signals): number {
  // Sorted by descending threshold so the first match is the highest tier reached.
  const tiers = [
    { minActive: 4, score: 0.9 },
    { minActive: 2, score: 0.78 },
    { minActive: 1, score: 0.65 },
  ];

  let activeCount = 0;
  for (const flag of Object.values(s)) {
    if (flag) activeCount += 1;
  }

  const tier = tiers.find(({ minActive }) => activeCount >= minActive);
  return tier ? tier.score : 0.5;
}

/**
 * Routes a free-form developer prompt to a primary skill plus supporting skills.
 *
 * Asks a follow-up question when MCP and REST intents both appear, or when
 * routing falls back to `zoom-general`.
 *
 * @param query - The developer prompt.
 * @returns The complete handoff contract for the prompt.
 */
export function routeComplexQuery(query: string): RouteDecision {
  const detected = detectSignals(query);
  const primary = pickPrimarySkill(detected);
  const chain = buildChain(primary, detected);
  const conflicts = validateDecision(primary, detected);

  // Each candidate question is paired with the condition under which it is asked.
  const candidateQuestions: Array<[boolean, string]> = [
    [
      detected.mcp && detected.restApi,
      'Do you want deterministic REST API automation, AI-agent MCP tooling, or a hybrid of both?',
    ],
    [
      primary === 'zoom-general',
      'Do you need SDK embed behavior, API resource automation, or event ingestion?',
    ],
  ];
  const chainLabel = chain.join(',') || 'none';

  return {
    primarySkill: primary,
    chainedSkills: chain,
    confidence: confidenceFromSignals(detected),
    rationale: [`primary=${primary}`, `signals=${JSON.stringify(detected)}`, `chained=${chainLabel}`],
    needsClarification: candidateQuestions.filter(([shouldAsk]) => shouldAsk).map(([, question]) => question),
    warnings: conflicts,
  };
}
```

## Handoff Contract (Example Output)

```json
{
  "primarySkill": "zoom-meeting-sdk",
  "chainedSkills": ["zoom-oauth", "zoom-rest-api", "zoom-webhooks"],
  "confidence": 0.9,
  "rationale": [
    "primary=zoom-meeting-sdk",
    "signals={\"meetingEmbed\":true,\"restApi\":true,\"webhooks\":true,...}",
    "chained=zoom-oauth,zoom-rest-api,zoom-webhooks"
  ],
  "needsClarification": [],
  "warnings": [
    "mixed SDK + REST intent; keep SDK as primary and use REST only for resource workflows"
  ]
}
```

## Error Handling Expectations

- Unknown/low-signal prompts route to `zoom-general` with one clarifying question.
- Conflicting signals do not fail hard; produce warnings and preserve guardrails.
- Routing should be deterministic for the same normalized prompt.
