# OAuth Scopes

OAuth scopes define which Zoom resources your app can access and which operations it can perform on them.

## Overview

Scopes are the permissions your app requests during OAuth authorization. Request only the scopes your app's features actually use.
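
A minimal sketch of an authorization request. The required scopes are configured when you build the OAuth app in the Zoom App Marketplace, and the authorization URL carries `response_type`, `client_id`, `redirect_uri`, and `state`. The helper `build_authorize_url`, the client ID, and the redirect URI are hypothetical placeholders.

```python
import secrets
from urllib.parse import urlencode


def build_authorize_url(endpoint, client_id, redirect_uri, state):
    """Hypothetical helper: build an authorization-code request URL."""
    params = {
        "response_type": "code",
        "client_id": client_id,
        "redirect_uri": redirect_uri,
        # Random value to compare on the callback, guarding against CSRF.
        "state": state,
    }
    return f"{endpoint}?{urlencode(params)}"


url = build_authorize_url(
    "https://zoom.us/oauth/authorize",
    "CLIENT_ID",  # placeholder client ID
    "https://app.example.com/callback",  # placeholder redirect URI
    secrets.token_urlsafe(16),
)
```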

## IMPORTANT: Scope Types

**The scopes available to your app depend on its OAuth type:**

| OAuth Type | Scope Suffix | Access Level | Example |
|------------|--------------|--------------|---------|
| **User OAuth** | (none) | Current user's data only | `meeting:read` |
| **Admin OAuth** | `:admin` | All users in account | `meeting:read:admin` |
| **Server-to-Server (S2S)** | `:admin` | All users in account (no user consent) | `meeting:read:admin` |

### Key Differences

- **User scopes** (e.g. `meeting:read`): Access only the authenticated user's data
- **Admin scopes** (e.g. `meeting:read:admin`): Access data for ALL users in the account
- **S2S OAuth**: Uses admin-level scopes without a user login or consent step; intended for backend integrations
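
To illustrate why S2S needs no user login, this sketch builds (but does not send) a token request authenticated only with the app's own credentials. The token URL, the `account_credentials` grant type, the `account_id` field, and the use of HTTP Basic authentication are assumptions to verify against Zoom's S2S documentation. The helper name and credential values are hypothetical.

```python
import base64
from urllib.parse import urlencode
from urllib.request import Request

# Assumption: token endpoint; confirm in the official documentation.
TOKEN_URL = "https://zoom.us/oauth/token"


def build_s2s_token_request(account_id, client_id, client_secret):
    """Hypothetical helper: prepare a token request with no user involved."""
    # Assumption: the app authenticates with HTTP Basic (client_id:client_secret).
    credentials = base64.b64encode(f"{client_id}:{client_secret}".encode()).decode()
    # Assumption: grant type and field names.
    body = urlencode(
        {"grant_type": "account_credentials", "account_id": account_id}
    ).encode()
    return Request(
        TOKEN_URL,
        data=body,
        method="POST",
        headers={
            "Authorization": f"Basic {credentials}",
            "Content-Type": "application/x-www-form-urlencoded",
        },
    )


# Placeholder credentials; load real values from a secret store.
request = build_s2s_token_request("ACCOUNT_ID", "CLIENT_ID", "CLIENT_SECRET")
```

The request involves no redirect URI and no authorization code, which is what separates it from the user and admin flows.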

### Choosing the Right Scope Type

| Use Case | OAuth Type | Scope Example |
|----------|------------|---------------|
| User manages their own meetings | User OAuth | `meeting:write` |
| Admin dashboard for all users | Admin OAuth | `meeting:read:admin` |
| Backend automation (no user login) | Server-to-Server | `meeting:write:admin` |
| Bot that creates meetings for users | Server-to-Server | `meeting:write:admin` |
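
The choices in this table reduce to two questions: does a user log in, and does the app need data for all users? A minimal sketch, where `choose_scope` and its parameters are hypothetical names:

```python
def choose_scope(base_scope, *, user_logs_in, all_users):
    """Hypothetical helper: return (OAuth type, scope) for a use case."""
    if not user_logs_in:
        # Backend automation and bots: S2S always uses admin-level scopes.
        return "Server-to-Server", f"{base_scope}:admin"
    if all_users:
        # A logged-in admin working with data for the whole account.
        return "Admin OAuth", f"{base_scope}:admin"
    # A logged-in user working with their own data: no suffix.
    return "User OAuth", base_scope


# Admin dashboard for all users
print(choose_scope("meeting:read", user_logs_in=True, all_users=True))
# ('Admin OAuth', 'meeting:read:admin')
```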

## Common Scopes

### Meetings

| User Scope | Admin Scope | Description |
|------------|-------------|-------------|
| `meeting:read` | `meeting:read:admin` | View meeting details |
| `meeting:write` | `meeting:write:admin` | Create, update, delete meetings |
| `meeting:master` | `meeting:master:admin` | Full meeting access |

### Users

| User Scope | Admin Scope | Description |
|------------|-------------|-------------|
| `user:read` | `user:read:admin` | View user profile |
| `user:write` | `user:write:admin` | Update user settings |
| `user:master` | `user:master:admin` | Full user access |

### Recordings

| User Scope | Admin Scope | Description |
|------------|-------------|-------------|
| `recording:read` | `recording:read:admin` | View/download recordings |
| `recording:write` | `recording:write:admin` | Delete recordings |
| `recording:master` | `recording:master:admin` | Full recording access |

### Webinars

| User Scope | Admin Scope | Description |
|------------|-------------|-------------|
| `webinar:read` | `webinar:read:admin` | View webinar details |
| `webinar:write` | `webinar:write:admin` | Create, update webinars |
| `webinar:master` | `webinar:master:admin` | Full webinar access |

### Reports

| User Scope | Admin Scope | Description |
|------------|-------------|-------------|
| `report:read` | `report:read:admin` | View reports and analytics |
| `report:master` | `report:master:admin` | Full report access |
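
One way to use these tables is to map each operation your app performs to its scope and derive the request list from that map. In this sketch the operation names and `scopes_for` are hypothetical; the scope strings come from the tables above.

```python
# Hypothetical operation names mapped to user-level scopes from the tables.
OPERATION_SCOPES = {
    "view_meeting": "meeting:read",
    "create_meeting": "meeting:write",
    "delete_meeting": "meeting:write",
    "view_profile": "user:read",
    "download_recording": "recording:read",
    "delete_recording": "recording:write",
    "update_webinar": "webinar:write",
}


def scopes_for(operations, admin=False):
    """Hypothetical helper: return the deduplicated scopes for the operations."""
    suffix = ":admin" if admin else ""
    # The set removes duplicates; sorting keeps the output stable.
    return sorted({OPERATION_SCOPES[op] + suffix for op in operations})


print(scopes_for(["create_meeting", "delete_meeting", "download_recording"]))
# ['meeting:write', 'recording:read']
```

Deriving the list this way means a scope drops out of the request as soon as the last operation that needs it is removed.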

## Scope Patterns

| Pattern | Meaning |
|---------|---------|
| `resource:read` | Read-only access (current user) |
| `resource:write` | Read and write access (current user) |
| `resource:master` | Full access including delete (current user) |
| `resource:read:admin` | Read-only access (all account users) |
| `resource:write:admin` | Read and write access (all account users) |
| `resource:master:admin` | Full access including delete (all account users) |
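
These patterns can be parsed to check locally whether a granted scope is likely to cover a required one. A minimal sketch that follows the table: `write` includes `read`, `master` is full access, and an `:admin` scope reaches all account users. `Scope`, `parse_scope`, and `covers` are hypothetical names.

```python
from typing import NamedTuple


class Scope(NamedTuple):
    """Hypothetical parsed form of resource:level[:admin]."""

    resource: str
    level: str
    admin: bool


def parse_scope(text):
    parts = text.split(":")
    if len(parts) == 2:
        return Scope(parts[0], parts[1], False)
    if len(parts) == 3 and parts[2] == "admin":
        return Scope(parts[0], parts[1], True)
    raise ValueError(f"unrecognized scope pattern: {text}")


def covers(granted, required):
    """Return True if the granted scope appears to satisfy the required one."""
    have, need = parse_scope(granted), parse_scope(required)
    # Per the table: write includes read, and master is full access.
    level_ok = (
        have.level == need.level
        or (have.level == "write" and need.level == "read")
        or (have.level == "master" and need.level in ("read", "write"))
    )
    # Per the table: admin reaches all account users, a user scope only the current user.
    reach_ok = have.admin or not need.admin
    return have.resource == need.resource and level_ok and reach_ok


print(covers("meeting:write:admin", "meeting:read"))  # True
print(covers("meeting:write", "meeting:read:admin"))  # False
```

A check like this is only a hint for your own UI or logging; the API response decides whether a call is allowed.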

## Best Practices

1. **Request minimum scopes** - Ask only for the scopes your features use
2. **Explain to users** - State why your app needs each scope
3. **Handle denied scopes** - Disable the affected feature gracefully instead of failing outright
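
The third practice can be sketched by comparing the scopes a token was granted against what each feature needs. This assumes the RFC 6749 convention: the token response lists granted scopes in a space-delimited `scope` field, and omitting the field means all requested scopes were granted. The feature names, `split_features`, and the sample response are hypothetical.

```python
# Hypothetical features and the scopes each one needs.
FEATURE_SCOPES = {
    "meeting_list": {"meeting:read"},
    "scheduling": {"meeting:write"},
    "recording_downloads": {"recording:read"},
}


def split_features(token_response, requested):
    """Hypothetical helper: return (enabled, disabled) feature name lists."""
    # Assumption: a missing "scope" field means everything requested was granted.
    granted = set(token_response.get("scope", " ".join(requested)).split())
    enabled, disabled = [], []
    for feature, needed in FEATURE_SCOPES.items():
        # Enable a feature only when every scope it needs was granted.
        (enabled if needed <= granted else disabled).append(feature)
    return enabled, disabled


requested = ["meeting:read", "meeting:write", "recording:read"]
response = {"scope": "meeting:read meeting:write"}  # illustrative response
print(split_features(response, requested))
# (['meeting_list', 'scheduling'], ['recording_downloads'])
```

The `disabled` list gives the UI what it needs to hide a feature or to explain which permission is missing.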

## Resources

- **Scopes reference**: https://developers.zoom.us/docs/integrations/oauth-scopes/
