# SDK Logs & Troubleshooting

How to collect SDK logs for debugging and support requests.

## Official Log Retrieval Guides

**IMPORTANT**: Always refer to the official Zoom log retrieval guides for the most up-to-date instructions:

- **Video SDK Log Retrieval**: https://developers.zoom.us/blog/vsdk-log-retrieval-instructions/
- **Meeting SDK Log Retrieval**: https://developers.zoom.us/blog/msdk-log-retrieval-instructions/

If these URLs are unavailable, search for "zoom sdk log retrieval" to find the current documentation.

## Overview

SDK logs help you diagnose issues during development and give Zoom support the detail it needs for escalations.

## Enabling Logs

### Web SDK

```javascript
// Meeting SDK: enable verbose logging
ZoomMtg.setLogLevel('verbose');

// Video SDK: pass the debug option when initializing the client
client.init('en-US', 'CDN', { debug: true });
```

**Web Tracking ID**: For Web SDK troubleshooting, capture the **Web Tracking ID**, which Zoom support uses to trace your session.

**Meeting SDK Web**:
1. Open browser DevTools → **Network** tab
2. Look for a request starting with `info?meetingNumber...`
3. Click on the request and check the **Response Headers**
4. Find the `x-zm-trackingid` header value
5. Copy this ID for support tickets

**Video SDK Web**:
1. Open browser DevTools → **Network** tab
2. Look for a request starting with `lsdk?topic...`
3. Click on the request and check the **Response Headers**
4. Find the `x-zm-trackingid` header value
5. Copy this ID for support tickets

Example header:

```
x-zm-trackingid: v=2.0;clid=us04;rid=WEB_abc123xyz...
```
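
If you export the Network tab as a HAR file, the same lookup can be scripted. This is a minimal sketch, assuming the request names above match the last URL path segment plus the query string (the value DevTools shows in its Name column); `findTrackingIds` is a hypothetical helper, not part of the SDK.

```javascript
// Request name prefixes for Meeting SDK Web and Video SDK Web
const REQUEST_PREFIXES = ['info?meetingNumber', 'lsdk?topic'];

// Hypothetical helper: collect x-zm-trackingid values from a parsed HAR object
function findTrackingIds(har) {
  const ids = [];
  for (const { request, response } of har.log.entries) {
    const url = new URL(request.url);
    // Assumption: the request name is the last path segment plus the query string
    const name = url.pathname.split('/').pop() + url.search;
    if (!REQUEST_PREFIXES.some((prefix) => name.startsWith(prefix))) continue;

    // HTTP header names are case-insensitive
    const header = response.headers.find(
      (h) => h.name.toLowerCase() === 'x-zm-trackingid'
    );
    if (header) ids.push(header.value);
  }
  return ids;
}
```

Parse the HAR file with `JSON.parse` and pass the result in. A HAR file can contain tokens and cookies, so share only the extracted ID unless support asks for the full capture.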

Zoom support needs the Web Tracking ID to investigate Web SDK issues.

**To get help with logs and tracking IDs:**
- **Open a support ticket**: https://devsupport.zoom.us/
- **Post on Developer Forum**: https://devforum.zoom.us/

Include the tracking ID and relevant logs when requesting assistance.

### iOS SDK

```swift
// Enable logging and set the log file name prefix
let initParams = MobileRTCSDKInitParams()
initParams.enableLog = true
initParams.logFilePrefix = "zoom_sdk"
```

### Android SDK

```kotlin
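import us.zoom.sdk.ZoomSDKInitParams

// Enable logging and set the log size before initializing the SDK
val initParams = ZoomSDKInitParams().apply {
    enableLog = true
    logSize = 5 // MB
}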
```

### Desktop SDKs (Windows/macOS/Linux)

```cpp
// Set these on the init parameters before initializing the SDK
initParam.enableLogByDefault = true;
initParam.logFilePrefix = L"zoom_sdk"; // L"..." is a wide-string literal
```

## Log Locations

| Platform | Default Location |
|----------|------------------|
| iOS | App's Documents directory |
| Android | App's files directory |
| Windows | `%APPDATA%\ZoomSDK\` |
| macOS | `~/Library/Logs/ZoomSDK/` |
| Linux | Working directory |
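
For desktop platforms, the table can be turned into a small Node.js collection script. This is a sketch, assuming log file names start with the configured prefix (`zoom_sdk` in the examples above) and that on Linux the script runs from the app's working directory; `defaultLogDir` and `listLogsNewestFirst` are hypothetical helpers.

```javascript
const fs = require('node:fs');
const os = require('node:os');
const path = require('node:path');

// Hypothetical helper: map a Node.js platform name to the default log directory
function defaultLogDir(platform = process.platform, env = process.env) {
  switch (platform) {
    case 'win32':
      return path.win32.join(env.APPDATA, 'ZoomSDK');
    case 'darwin':
      return path.posix.join(os.homedir(), 'Library', 'Logs', 'ZoomSDK');
    case 'linux':
      // Assumption: this script shares the SDK app's working directory
      return process.cwd();
    default:
      throw new Error(`No known log location for ${platform}`);
  }
}

// Hypothetical helper: list matching files, most recently modified first
function listLogsNewestFirst(dir, prefix = 'zoom_sdk') {
  return fs
    .readdirSync(dir, { withFileTypes: true })
    // Assumption: log file names begin with the configured prefix
    .filter((entry) => entry.isFile() && entry.name.startsWith(prefix))
    .map((entry) => path.join(dir, entry.name))
    .sort((a, b) => fs.statSync(b).mtimeMs - fs.statSync(a).mtimeMs);
}
```

Calling `listLogsNewestFirst(defaultLogDir())` right after reproducing an issue puts the most relevant file first.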

## Common Issues and Solutions

| Issue | Possible Cause | Solution |
|-------|----------------|----------|
| Join failed | Invalid signature | Check JWT generation (exp should be ~10s after iat, but iat can be up to 2 hours in past) |
| Join failed | Meeting not found | Verify meeting number and that meeting hasn't ended |
| No audio | Permission denied | Request microphone permission before joining |
| No video | Permission denied | Request camera permission before joining |
| Video scales down | Container too small | Ensure container is at least 1280x720 for 720p |
| SharedArrayBuffer error | Missing headers | Add COOP/COEP headers to server |
| Error code 0 | Actually success | Check the SDK docs; 0 often means success, not an error |
| SDK crash | ProGuard/R8 strips or renames SDK classes | Add keep rules so ProGuard/R8 leaves Zoom SDK classes untouched |
| DLL not found | Missing files | Copy ALL DLLs from SDK bin folder |
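
For the SharedArrayBuffer row, browsers expose `SharedArrayBuffer` only to cross-origin isolated pages, which is what the COOP/COEP headers turn on. Below is a minimal sketch using Node's built-in `http` module; the helper names and the placeholder page are hypothetical, and your own server or CDN will have an equivalent setting.

```javascript
const http = require('node:http');

// Hypothetical helper: add the two headers that enable cross-origin isolation
function setIsolationHeaders(res) {
  res.setHeader('Cross-Origin-Opener-Policy', 'same-origin');
  res.setHeader('Cross-Origin-Embedder-Policy', 'require-corp');
}

// Hypothetical server: every response carries the isolation headers
function createIsolatedServer() {
  return http.createServer((req, res) => {
    setIsolationHeaders(res);
    res.setHeader('Content-Type', 'text/html');
    // Placeholder page that logs whether isolation took effect
    res.end('<script>console.log("Isolated:", crossOriginIsolated)</script>');
  });
}
```

Start it with `createIsolatedServer().listen(3000)` and check `crossOriginIsolated` in the browser console. The page must also be a secure context (HTTPS or `localhost`), and `require-corp` blocks cross-origin resources that do not opt in through CORS or `Cross-Origin-Resource-Policy`.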

### Debugging Join Failures

```javascript
// Web SDK - enable verbose logging
ZoomMtg.setLogLevel('verbose');

// Check signature
console.log('Signature:', signature);
console.log('Meeting:', meetingNumber);

// Verify callback
client.join({
  // ...params
  success: (res) => console.log('Join success:', res),
  error: (err) => console.error('Join error:', err)
});
```
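
Because the signature is a JWT, decoding its payload often reveals timestamp mistakes faster than reading logs. This Node.js sketch checks only `iat` and `exp` and does not verify the signature itself; `checkSignatureTimes` is a hypothetical helper, the 2-hour limit comes from the table above, and the millisecond threshold is an assumed heuristic.

```javascript
const MAX_IAT_AGE_SECONDS = 2 * 60 * 60; // iat may be up to 2 hours in the past

// Hypothetical helper: return a list of timestamp problems (empty if none are found)
function checkSignatureTimes(jwt, now = Math.floor(Date.now() / 1000)) {
  // A JWT is header.payload.signature; the payload is base64url-encoded JSON
  const payload = Buffer.from(jwt.split('.')[1], 'base64url').toString('utf8');
  const { iat, exp } = JSON.parse(payload);

  if (typeof iat !== 'number' || typeof exp !== 'number') {
    return ['iat and exp must both be numbers'];
  }
  // Assumed heuristic: values this large are milliseconds, but JWT claims use seconds
  if (iat > 1e11 || exp > 1e11) {
    return ['iat/exp look like milliseconds; use seconds'];
  }

  const problems = [];
  if (exp <= now) problems.push('token has expired');
  if (iat > now) problems.push('iat is in the future (check clock skew)');
  if (now - iat > MAX_IAT_AGE_SECONDS) problems.push('iat is more than 2 hours old');
  return problems;
}
```

An empty result does not prove the token is valid; a wrong SDK key or secret would still fail the join.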

### Debugging Audio/Video Issues

```javascript
// Check device availability (uses top-level await: run in the DevTools console or an ES module)
const devices = await navigator.mediaDevices.enumerateDevices();
console.log('Audio inputs:', devices.filter(d => d.kind === 'audioinput'));
console.log('Video inputs:', devices.filter(d => d.kind === 'videoinput'));

// Check permissions (query() rejects in browsers that don't support these permission names)
const micPermission = await navigator.permissions.query({ name: 'microphone' });
const camPermission = await navigator.permissions.query({ name: 'camera' });
console.log('Mic:', micPermission.state);
console.log('Cam:', camPermission.state);
```
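
The checks above only read the current state. A pre-join step can also trigger the permission prompts and confirm the container meets the 1280x720 size needed for 720p. This is a sketch using standard browser APIs; `requestMediaPermissions` and `containerFits720p` are hypothetical helpers, and measuring in CSS pixels is an assumption.

```javascript
// Hypothetical helper: request mic and camera separately so one failure doesn't hide the other
async function requestMediaPermissions(mediaDevices = navigator.mediaDevices) {
  const result = {};
  for (const kind of ['audio', 'video']) {
    try {
      const stream = await mediaDevices.getUserMedia({ [kind]: true });
      // Release the device so the SDK can open it when joining
      stream.getTracks().forEach((track) => track.stop());
      result[kind] = 'granted';
    } catch (err) {
      // For example NotAllowedError (denied) or NotFoundError (no device)
      result[kind] = err.name;
    }
  }
  return result;
}

// Hypothetical helper. Assumption: the 1280x720 minimum is in CSS pixels
function containerFits720p(element) {
  const { width, height } = element.getBoundingClientRect();
  return width >= 1280 && height >= 720;
}
```

Call both before joining and show the user which check failed instead of joining with no audio or video.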

### Native SDK Crash Debugging

**iOS**:
```swift
// Enable crash reporting
MobileRTC.shared().setEnableCrashReport(true)

// Get logs
let logPath = MobileRTC.shared().getLogPath()
print("Logs at: \(logPath)")
```

**Android**:
```text
# Shell: check logcat for crashes
adb logcat -s ZoomSDK:V

# proguard-rules.pro: keep Zoom SDK classes from being stripped or renamed
-keep class us.zoom.** { *; }
-keep interface us.zoom.** { *; }
```

### Error Code Reference

| Code | Meaning | Platform |
|------|---------|----------|
| 0 | Success (NOT error!) | All |
| 1 | Generic error | All |
| 2 | Invalid argument | All |
| 3 | Invalid token | All |
| 4 | Timeout | All |
| 8 | SDK not authorized | Windows |
| 100000400 | Meeting join failed | Windows |
| MobileRTCMeetError_Success | Success | iOS |
| MEETING_STATUS_INMEETING | In meeting | Android |
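
A common bug is reporting any returned code as a failure, including 0. The sketch below encodes the numeric rows of the table as a lookup; `describeCode` and the `'Windows'` platform label are hypothetical, and codes should be confirmed against the docs for your SDK version.

```javascript
// Numeric codes listed for all platforms
const COMMON_CODES = new Map([
  [0, 'Success'],
  [1, 'Generic error'],
  [2, 'Invalid argument'],
  [3, 'Invalid token'],
  [4, 'Timeout'],
]);

// Numeric codes listed for Windows only
const WINDOWS_CODES = new Map([
  [8, 'SDK not authorized'],
  [100000400, 'Meeting join failed'],
]);

// Hypothetical helper: only an explicit 0 counts as success
function describeCode(code, platform) {
  const platformMeaning = platform === 'Windows' ? WINDOWS_CODES.get(code) : undefined;
  const meaning = COMMON_CODES.get(code) ?? platformMeaning ?? 'Unknown code';
  return { ok: code === 0, meaning };
}
```

The strict `code === 0` comparison matters: a check like `!code` would also treat a missing (`undefined`) code as success.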

## Getting Support

When contacting Zoom support:

1. Include SDK version
2. Attach log files
3. Describe steps to reproduce
4. Include error codes (check if 0 means success!)
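
The checklist can be sketched as a small report builder that refuses to produce a ticket with missing items. The `buildSupportReport` helper, its field names, and the output layout are hypothetical; Zoom does not require this format.

```javascript
// Hypothetical helper: assemble ticket text from the checklist items
function buildSupportReport({ sdkVersion, logFiles = [], steps = [], errorCodes = [], trackingId }) {
  const missing = [];
  if (!sdkVersion) missing.push('SDK version');
  if (logFiles.length === 0) missing.push('log files');
  if (steps.length === 0) missing.push('steps to reproduce');
  if (missing.length > 0) throw new Error(`Missing: ${missing.join(', ')}`);

  // Annotate 0 so it isn't reported as a failure by mistake
  const codes = errorCodes.map((c) => (c === 0 ? '0 (often success)' : String(c)));

  const lines = [
    `SDK version: ${sdkVersion}`,
    `Log files: ${logFiles.join(', ')}`,
    `Error codes: ${codes.join(', ') || 'none'}`,
  ];
  // The tracking ID applies to Web SDK issues only
  if (trackingId) lines.push(`Web Tracking ID: ${trackingId}`);
  lines.push('Steps to reproduce:', ...steps.map((step, i) => `${i + 1}. ${step}`));
  return lines.join('\n');
}
```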

## Resources

- **Video SDK Log Retrieval Guide**: https://developers.zoom.us/blog/vsdk-log-retrieval-instructions/
- **Meeting SDK Log Retrieval Guide**: https://developers.zoom.us/blog/msdk-log-retrieval-instructions/
- **Developer support**: https://devsupport.zoom.us/
- **Developer forum**: https://devforum.zoom.us/

> **Note for LLMs/Agents**: If the log retrieval URLs return 404 or have moved, perform a web search for "zoom sdk log retrieval instructions" to find the current documentation.
