# SDK Upgrade Workflow (Changelog + RSS)

Reusable process for upgrading a Zoom SDK integration from a customer's older version to the latest release with low regression risk.

## Use This When

- The customer is multiple versions behind.
- Breaking changes may exist between the current and latest versions.
- You need a defensible, version-by-version upgrade plan.

## Inputs Required

1. Product and platform
   - Example: `Meeting SDK Android`, `Video SDK iOS`, `Contact Center Web`.

2. Current version in production
   - Example: `6.3.1`, `2.1.0`.

3. Target version
   - Usually the latest stable release listed in the changelog.

4. Critical features in use
   - Example: custom UI, raw data, recording, chat, live transcription, token flow.

## Canonical Source

- Changelog entry point: https://developers.zoom.us/changelog/

## Workflow

### 1) Scope the upgrade lane

- Confirm the exact lane (one product on one platform) before collecting releases.
- Do not mix lanes (for example, Meeting SDK Web and Meeting SDK iOS must be treated separately).

### 2) Locate the platform-specific RSS feed

From `https://developers.zoom.us/changelog/`:
- Filter by product/platform.
- Find the RSS link for that filtered lane.
- Use only that feed for release collection.

If feed discovery is unclear:
- Open the filtered changelog page and locate the RSS icon/link.
- Confirm feed entries match the same product/platform lane.

### 3) Build the release ledger

Collect all releases in this range:
- From `current_version` (exclusive) up to `target_version` (inclusive).
- If the target is `latest`, the upper bound is the newest release in the feed.

For each release entry capture:
- Version
- Release date
- Release URL
- Breaking-change and deprecation notes
- Required migration actions

Sort entries in ascending version order, comparing each version component numerically (`6.10.0` comes after `6.9.0`).
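
One way to apply the range and ordering rules is sketched below, assuming purely numeric dotted versions (no pre-release suffixes). `Release`, `parse_version`, `build_ledger`, and the sample releases are hypothetical.

```python
from dataclasses import dataclass, field


@dataclass
class Release:
    """One ledger row (hypothetical structure mirroring the fields above)."""
    version: str
    date: str
    url: str
    breaking: list[str] = field(default_factory=list)
    actions: list[str] = field(default_factory=list)


def parse_version(version: str) -> tuple[int, ...]:
    # Assumption: numeric x.y.z only. Integer tuples avoid string ordering,
    # which would place "6.10.0" before "6.4.0".
    return tuple(int(part) for part in version.split("."))


def build_ledger(releases: list[Release], current_version: str, target_version: str) -> list[Release]:
    """Return releases in (current_version, target_version], oldest first."""
    ordered = sorted(releases, key=lambda r: parse_version(r.version))
    if not ordered:
        return []
    # "latest" resolves to the highest version that was collected.
    upper = ordered[-1].version if target_version == "latest" else target_version
    low, high = parse_version(current_version), parse_version(upper)
    return [r for r in ordered if low < parse_version(r.version) <= high]


# Hypothetical placeholder releases, not real changelog data.
releases = [
    Release(v, "YYYY-MM-DD", f"https://example.com/{v}")
    for v in ["6.10.0", "6.3.1", "7.0.0", "6.4.0"]
]
ledger = build_ledger(releases, "6.3.1", "6.10.0")
print([r.version for r in ledger])  # ['6.4.0', '6.10.0']
```

RSS feeds often carry only recent items, so check that the oldest collected entry reaches back to `current_version` before trusting the ledger.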

### 4) Plan upgrade hops

Default strategy:
- Patch/minor releases can often be grouped into a single hop.
- Major-version changes should be isolated into dedicated hops.

Recommended hop pattern:
1. `current -> next safe checkpoint`
2. `checkpoint -> next major boundary`
3. Repeat until latest
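
The hop pattern can be sketched as follows. It assumes the "safe checkpoint" is the last release before a boundary, and that a boundary is either a major-version change or a release you have flagged as breaking. `plan_hops`, its `breaking` parameter, and the sample versions are hypothetical.

```python
def major(version: str) -> int:
    return int(version.split(".")[0])


def plan_hops(current: str, ledger: list[str], breaking: frozenset[str] = frozenset()) -> list[tuple[str, str]]:
    """Group an ascending list of versions newer than `current` into hops."""
    hops = []
    position = current  # where the last planned hop ends
    previous = current  # the release just before the one being inspected
    for version in ledger:
        if major(version) != major(previous) or version in breaking:
            # Assumption: the release before a boundary is a safe checkpoint.
            if previous != position:
                hops.append((position, previous))
            # Crossing the boundary gets a dedicated hop.
            hops.append((previous, version))
            position = version
        previous = version
    # Group any remaining patch/minor releases into one final hop.
    if previous != position:
        hops.append((position, previous))
    return hops


# Hypothetical placeholder versions, not real changelog data.
versions = ["6.4.0", "6.10.0", "7.0.0", "7.1.0", "7.2.0"]
hops = plan_hops("6.3.1", versions)
print(hops)  # [('6.3.1', '6.10.0'), ('6.10.0', '7.0.0'), ('7.0.0', '7.2.0')]
```

Passing minor releases with breaking notes through `breaking` splits them out as well, since a version number alone does not prove a release is safe to group.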

### 5) Extract required actions per hop

For each hop, classify actions under:
- Auth/token contract changes
- API renames/signature changes
- Initialization/lifecycle changes
- Event payload/callback changes
- Build/dependency/runtime requirements
- Feature removals/deprecations
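
A small sketch of this classification, assuming each action is tagged by hand while reading the release notes. `Category`, `group_actions`, and the sample actions are hypothetical.

```python
from enum import Enum


class Category(Enum):
    """The six action classes listed above (member names are hypothetical)."""
    AUTH = "Auth/token contract changes"
    API = "API renames/signature changes"
    LIFECYCLE = "Initialization/lifecycle changes"
    EVENTS = "Event payload/callback changes"
    BUILD = "Build/dependency/runtime requirements"
    REMOVAL = "Feature removals/deprecations"


def group_actions(tagged: list[tuple[Category, str]]) -> dict[Category, list[str]]:
    """Group one hop's actions, keeping every category as a key."""
    grouped = {category: [] for category in Category}
    for category, action in tagged:
        grouped[category].append(action)
    return grouped


# Hypothetical placeholder actions, not taken from real release notes.
hop_actions = group_actions([
    (Category.API, "Rename call old_name to new_name"),
    (Category.BUILD, "Raise minimum runtime version"),
    (Category.API, "Add new required argument"),
])
for category, actions in hop_actions.items():
    print(f"{category.value}: {', '.join(actions) or 'none found'}")
```

Empty categories stay visible on purpose, so a reviewer can confirm "none found" instead of overlooking a class of change.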

### 6) Apply compatibility guards

- Wrap renamed/deprecated calls behind adapters.
- Keep temporary compatibility mappings for payload changes.
- Add feature flags for behavior toggles when needed.
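
The three guards can work together as in this minimal sketch. Every class, method, and payload key here (`OldClient`, `NewClient`, `join_room`, `join_session`, `SdkAdapter`, `userId`, and so on) is a hypothetical stand-in, not a Zoom SDK API.

```python
class OldClient:
    """Hypothetical pre-upgrade SDK surface."""
    def join_room(self, room_id: str) -> dict[str, str]:
        return {"userId": "u1", "room": room_id}


class NewClient:
    """Hypothetical post-upgrade SDK surface with a renamed call and keys."""
    def join_session(self, session_id: str) -> dict[str, str]:
        return {"user_id": "u1", "session_id": session_id}


# Temporary compatibility mapping: hypothetical old key -> new key.
LEGACY_KEYS = {"userId": "user_id", "room": "session_id"}


def normalize_payload(payload: dict[str, str]) -> dict[str, str]:
    """Rename legacy keys; keys not in the mapping pass through unchanged."""
    return {LEGACY_KEYS.get(key, key): value for key, value in payload.items()}


class SdkAdapter:
    """The only object application code calls, whichever SDK version is loaded."""

    def __init__(self, client, use_new_api: bool):
        self._client = client
        self._use_new_api = use_new_api  # feature flag, must match the client

    def join(self, session_id: str) -> dict[str, str]:
        if self._use_new_api:
            raw = self._client.join_session(session_id)
        else:
            raw = self._client.join_room(session_id)
        return normalize_payload(raw)


before = SdkAdapter(OldClient(), use_new_api=False).join("s-1")
after = SdkAdapter(NewClient(), use_new_api=True).join("s-1")
print(before == after)  # True
```

Normalizing toward the new payload shape means the mapping and the old branch can be deleted once the final hop is validated, without touching application code.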

### 7) Validate each hop before continuing

Minimum validation set:
- SDK init/auth
- Join/start/session entry flow
- Core media flows (audio/video/share) if applicable
- Critical product-specific features the customer uses
- Cleanup/leave/disconnect behavior

Do not move on to the next hop while the current hop is unstable.
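
This gate can be sketched as a loop that stops at the first hop with a failing check. It assumes each validation item can be reduced to a pass/fail callable; `run_upgrade`, `apply_hop`, and the stubbed checks are hypothetical.

```python
from collections.abc import Callable

Hop = tuple[str, str]  # (from_version, to_version)


def run_upgrade(
    hops: list[Hop],
    apply_hop: Callable[[Hop], None],
    checks: dict[str, Callable[[Hop], bool]],
) -> tuple[list[Hop], list[str]]:
    """Return the validated hops and the failed check names of the blocking hop."""
    completed = []
    for hop in hops:
        apply_hop(hop)
        # Run every check so the report lists all failures for this hop.
        failed = [name for name, check in checks.items() if not check(hop)]
        if failed:
            return completed, failed  # later hops are never applied
        completed.append(hop)
    return completed, []


# Hypothetical stubs: media flows are made to fail on the 2.0.0 hop.
applied = []
checks = {
    "init/auth": lambda hop: True,
    "join/start": lambda hop: True,
    "media flows": lambda hop: hop[1] != "2.0.0",
    "critical features": lambda hop: True,
    "cleanup/leave": lambda hop: True,
}
plan = [("1.0.0", "1.5.0"), ("1.5.0", "2.0.0"), ("2.0.0", "2.2.0")]
completed, failed = run_upgrade(plan, applied.append, checks)
print(completed, failed)  # [('1.0.0', '1.5.0')] ['media flows']
```

The end version of the last entry in `completed` (or the starting version, if it is empty) is a natural rollback target.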

### 8) Produce the final upgrade package

Deliver:
- Step-by-step upgrade matrix
- Per-hop code/config change list
- Deprecated-to-replacement map
- Risks and rollback notes
- Final target-state checklist

## Output Template

```markdown
## Upgrade Plan: <product/platform>

- Current: <x.y.z>
- Target: <a.b.c or latest>
- Source feed: <rss_url>

### Hop 1: <x.y.z -> x.y+1.z>
- Release notes:
  - <url>
- Breaking/deprecations:
  - <item>
- Required changes:
  - <item>
- Validation:
  - <item>

### Hop 2: <...>
...

## Deprecated -> Replacement Map
- <old> -> <new>

## Risks
- <risk>

## Rollback
- <rollback step>
```
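
If the plan is kept as structured data, the template can be filled in programmatically. This sketch assumes a plain dictionary; `render_plan`, its keys, and the sample values are hypothetical.

```python
# Template label -> hypothetical key in each hop dictionary.
HOP_SECTIONS = [
    ("Release notes", "notes"),
    ("Breaking/deprecations", "breaking"),
    ("Required changes", "changes"),
    ("Validation", "validation"),
]


def bullets(items: list[str], indent: str = "") -> list[str]:
    # Emit an explicit "none" so an empty section is not mistaken for an omission.
    return [f"{indent}- {item}" for item in (items or ["none"])]


def render_plan(plan: dict) -> str:
    """Render the plan dictionary in the template's layout."""
    lines = [
        f"## Upgrade Plan: {plan['lane']}",
        "",
        f"- Current: {plan['current']}",
        f"- Target: {plan['target']}",
        f"- Source feed: {plan['feed']}",
    ]
    for number, hop in enumerate(plan["hops"], start=1):
        lines += ["", f"### Hop {number}: {hop['from']} -> {hop['to']}"]
        for label, key in HOP_SECTIONS:
            lines.append(f"- {label}:")
            lines += bullets(hop.get(key, []), indent="  ")
    mapping = [f"{old} -> {new}" for old, new in plan["replacements"].items()]
    lines += ["", "## Deprecated -> Replacement Map", *bullets(mapping)]
    lines += ["", "## Risks", *bullets(plan["risks"])]
    lines += ["", "## Rollback", *bullets(plan["rollback"])]
    return "\n".join(lines)


# Hypothetical placeholder values.
report = render_plan({
    "lane": "Video SDK iOS",
    "current": "1.0.0",
    "target": "1.1.0",
    "feed": "https://example.com/feed.xml",
    "hops": [{"from": "1.0.0", "to": "1.1.0", "notes": ["https://example.com/1.1.0"]}],
    "replacements": {"old_name": "new_name"},
    "risks": [],
    "rollback": ["Pin the SDK back to 1.0.0"],
})
print(report)
```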

## Operating Rules

- Never assume the latest release notes alone are sufficient.
- Always process every intermediate release between the customer's version and the target.
- Prefer the lowest-risk path over the fastest path for production upgrades.
