# AI Companion Integration

Integrate with Zoom AI Companion for meeting summaries, transcripts, and AI-powered features.

## Overview

Zoom AI Companion provides AI-powered features including:
- Meeting summaries (auto-generated)
- Meeting transcripts
- Real-time transcription
- Smart recording highlights
- Conversation archives

## What's Available via API

| Feature | API Access | Method |
|---------|------------|--------|
| Meeting Summaries | ✅ Yes | REST API |
| Meeting Transcripts | ✅ Yes | REST API (Cloud Recording) |
| Real-Time Transcripts | ✅ Yes | RTMS SDK |
| AI Companion Panel | ⚠️ Limited | Archive only |
| Conversation Archives | ✅ Yes | REST API |
| AI Controls in Meeting | ✅ Yes | Meeting SDK |

## Skills Needed

| Use Case | Skills |
|----------|--------|
| AI-agent search and tool invocation over Zoom meeting context | **zoom-mcp** |
| Get meeting summaries after meeting | **zoom-rest-api** |
| Get meeting transcripts in deterministic backend pipeline | **zoom-rest-api** + **zoom-webhooks** |
| Real-time transcript streaming | **rtms** |
| Control AI features in embedded meetings | **zoom-meeting-sdk** |

## Routing Modes

- Use **zoom-rest-api** when you need deterministic backend jobs, strict retry behavior, and explicit endpoint control.
- Use **zoom-mcp** when an AI system must discover and invoke Zoom tools dynamically.
- Use both when your architecture requires stable API automation plus AI-driven retrieval and assistance.

---

## Get Meeting Summary (REST API)

### Endpoint

```
GET /v2/meetings/{meetingUUID}/meeting_summary
```

### Prerequisites

1. Meeting Summary feature enabled in account settings
2. Server-to-Server OAuth app with admin scopes
3. Meeting must have ended with summary generated
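
The REST examples in this guide expect an `accessToken` from the Server-to-Server OAuth app. A minimal sketch of fetching and caching one, assuming Node.js 18+ and Zoom's `account_credentials` grant at `https://zoom.us/oauth/token` (confirm the request details against the current OAuth docs). `createTokenProvider`, its options, and the 60-second refresh margin are hypothetical.

```javascript
// Hypothetical helper: returns a function that yields a cached access token.
// fetchImpl and now are injectable so the caching logic can be tested offline.
function createTokenProvider({ accountId, clientId, clientSecret, fetchImpl = fetch, now = Date.now }) {
  let cached = null;

  return async function getAccessToken() {
    // Reuse the cached token until shortly before it expires
    if (cached && now() < cached.expiresAt) return cached.token;

    const credentials = Buffer.from(`${clientId}:${clientSecret}`).toString('base64');
    // Assumption: account_credentials grant with HTTP Basic client auth
    const response = await fetchImpl('https://zoom.us/oauth/token', {
      method: 'POST',
      headers: {
        'Authorization': `Basic ${credentials}`,
        'Content-Type': 'application/x-www-form-urlencoded'
      },
      body: new URLSearchParams({
        grant_type: 'account_credentials',
        account_id: accountId
      }).toString()
    });
    if (!response.ok) throw new Error(`Token request failed: ${response.status}`);

    const { access_token, expires_in } = await response.json();
    // Assumed margin: refresh 60 seconds early (expires_in is in seconds)
    cached = { token: access_token, expiresAt: now() + (expires_in - 60) * 1000 };
    return cached.token;
  };
}
```

Create the provider once at startup and call `await getAccessToken()` before each API request, so a long-running backend job does not fail on an expired token.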

### Example

```javascript
// Get meeting summary
async function getMeetingSummary(meetingUUID) {
  // Double-encode UUID if it contains / or //
  const encodedUUID = meetingUUID.startsWith('/') 
    ? encodeURIComponent(encodeURIComponent(meetingUUID))
    : encodeURIComponent(meetingUUID);
  
  const response = await fetch(
    `https://api.zoom.us/v2/meetings/${encodedUUID}/meeting_summary`,
    {
      headers: { 'Authorization': `Bearer ${accessToken}` }
    }
  );
  
  return response.json();
}

// Response example
{
  "meeting_uuid": "abc123...",
  "meeting_id": 12345678901,
  "meeting_topic": "Weekly Team Sync",
  "meeting_start_time": "2024-01-15T10:00:00Z",
  "meeting_end_time": "2024-01-15T10:45:00Z",
  "summary_start_time": "2024-01-15T10:00:00Z",
  "summary_end_time": "2024-01-15T10:45:00Z",
  "summary_content": {
    "summary": "The team discussed Q1 roadmap priorities...",
    "next_steps": [
      "John to finalize design specs by Friday",
      "Sarah to schedule customer interviews"
    ],
    "keywords": ["roadmap", "Q1", "design", "customers"]
  }
}
```

### Important Notes

- **Admin role required**: Standard users may not have access to this endpoint
- **Make the app admin-managed**: This resolves permission errors on the endpoint
- **UUID encoding**: Double-encode UUIDs that start with `/` or contain `//`
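
The encoding rule is easy to get wrong, so it can help to isolate it. A minimal sketch, assuming double encoding applies both to a leading `/` and to `//` anywhere in the UUID. `encodeMeetingUUID` is a hypothetical helper and the sample UUIDs are made up.

```javascript
// Hypothetical helper: makes a meeting UUID safe to place in a URL path.
function encodeMeetingUUID(uuid) {
  const once = encodeURIComponent(uuid);
  // Assumption: a leading / or any // requires a second encoding pass
  const needsDouble = uuid.startsWith('/') || uuid.includes('//');
  return needsDouble ? encodeURIComponent(once) : once;
}

console.log(encodeMeetingUUID('abc=='));  // abc%3D%3D
console.log(encodeMeetingUUID('/abc==')); // %252Fabc%253D%253D
console.log(encodeMeetingUUID('a//b==')); // a%252F%252Fb%253D%253D
```

The second pass turns each `%` into `%25`, which is why `%2F` becomes `%252F`.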

---

## Get Meeting Transcript (REST API)

Transcripts are accessed via the Cloud Recording API.

### Endpoint

```
GET /v2/meetings/{meetingId}/recordings
```

### Example

```javascript
async function getMeetingTranscript(meetingId) {
  const response = await fetch(
    `https://api.zoom.us/v2/meetings/${meetingId}/recordings`,
    {
      headers: { 'Authorization': `Bearer ${accessToken}` }
    }
  );
  
  const data = await response.json();
  
  // Find transcript files
  const transcriptFiles = data.recording_files.filter(
    file => file.file_type === 'TRANSCRIPT' || 
            file.file_type === 'CC' ||
            file.file_type === 'SUMMARY'
  );
  
  // Download transcript
  for (const file of transcriptFiles) {
    const transcriptResponse = await fetch(file.download_url, {
      headers: { 'Authorization': `Bearer ${accessToken}` }
    });
    
    if (file.file_extension === 'VTT') {
      const vttContent = await transcriptResponse.text();
      console.log('VTT Transcript:', vttContent);
    } else if (file.file_extension === 'JSON') {
      const jsonContent = await transcriptResponse.json();
      console.log('JSON Transcript:', jsonContent);
    }
  }
  
  return transcriptFiles;
}
```

### Transcript File Types

| File Type | Extension | Description |
|-----------|-----------|-------------|
| `TRANSCRIPT` | VTT, JSON | Full meeting transcript |
| `CC` | VTT | Closed captions |
| `SUMMARY` | JSON | AI-generated summary |
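
VTT files arrive as plain text, so most pipelines split them into cues before storing or analyzing them. A minimal sketch, assuming cues are separated by blank lines and that speaker names appear as a `Name: text` prefix (check this against your own files). `parseVtt` and the sample text are hypothetical, and this is not a full WebVTT parser.

```javascript
// Hypothetical helper: converts VTT text into { start, end, speaker, text } cues.
function parseVtt(vtt) {
  const cues = [];

  for (const block of vtt.replace(/\r\n/g, '\n').split(/\n{2,}/)) {
    const lines = block.trim().split('\n');
    const timingIndex = lines.findIndex(line => line.includes('-->'));
    if (timingIndex === -1) continue; // Skips the WEBVTT header block

    const [start, rest] = lines[timingIndex].split('-->').map(part => part.trim());
    const end = rest.split(/\s+/)[0]; // Drops cue settings after the end time
    const body = lines.slice(timingIndex + 1).join(' ');

    // Assumption: the speaker is written as "Name: text"
    const match = body.match(/^([^:]+):\s+(.*)$/);
    cues.push({
      start,
      end,
      speaker: match ? match[1] : null,
      text: match ? match[2] : body
    });
  }

  return cues;
}

// Made-up sample input
const sample = [
  'WEBVTT',
  '',
  '1',
  '00:00:01.000 --> 00:00:04.000',
  'John: Let us review the roadmap.'
].join('\n');

console.log(parseVtt(sample));
```

The speaker match is a heuristic: an unattributed cue that happens to contain a colon will be misread as having a speaker.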

---

## Webhooks for AI Content

Subscribe to webhook events to be notified when AI content is ready:

```javascript
// Webhook handler
app.post('/webhook', (req, res) => {
  const { event, payload } = req.body;
  
  switch (event) {
    case 'recording.transcript_completed':
      // Transcript is ready
      console.log('Transcript ready for meeting:', payload.object.uuid);
      fetchAndStoreTranscript(payload.object.uuid);
      break;
      
    case 'recording.completed':
      // Recording processing complete (may include summary)
      console.log('Recording ready:', payload.object.uuid);
      break;
      
    case 'meeting.ended':
      // Meeting ended - summary will be generated soon
      console.log('Meeting ended:', payload.object.uuid);
      break;
  }
  
  res.sendStatus(200);
});
```
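
The handler above trusts every request it receives. A minimal sketch of the checks to run first, assuming Zoom's HMAC-SHA256 scheme with the `x-zm-signature` and `x-zm-request-timestamp` headers and the `endpoint.url_validation` challenge (confirm the details against the current webhook docs). The function names are hypothetical.

```javascript
const { createHmac, timingSafeEqual } = require('node:crypto');

const hmacHex = (secret, message) =>
  createHmac('sha256', secret).update(message).digest('hex');

// Hypothetical helper: true if the request was signed with your secret token.
function isValidSignature(secretToken, headers, rawBody) {
  const timestamp = headers['x-zm-request-timestamp'];
  const received = headers['x-zm-signature'];
  if (!timestamp || !received) return false;

  // Assumption: the signed message is "v0:{timestamp}:{raw body}"
  const expected = Buffer.from(`v0=${hmacHex(secretToken, `v0:${timestamp}:${rawBody}`)}`);
  const actual = Buffer.from(received);

  // timingSafeEqual throws on unequal lengths, so compare lengths first
  return expected.length === actual.length && timingSafeEqual(expected, actual);
}

// Hypothetical helper: response body for the endpoint.url_validation event.
function urlValidationResponse(secretToken, plainToken) {
  return { plainToken, encryptedToken: hmacHex(secretToken, plainToken) };
}
```

With Express, the `verify` option of `express.json()` exposes the raw request buffer, which avoids signature mismatches caused by re-serializing `req.body`.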

---

## Real-Time Transcripts (RTMS)

For live transcript streaming during meetings, use the RTMS SDK.

### Prerequisites

- RTMS access approval from Zoom
- Server infrastructure for WebSocket connections

### Example

```javascript
import { RTMSClient } from "@zoom/rtms";

const client = new RTMSClient({
  clientId: process.env.ZOOM_CLIENT_ID,
  clientSecret: process.env.ZOOM_CLIENT_SECRET,
  secretToken: process.env.ZOOM_SECRET_TOKEN
});

// Connect to meeting
await client.joinMeeting({
  meetingUuid: meetingUUID,
  streamId: streamId,
  serverUrl: "wss://rtms.zoom.us"
});

// Listen for transcript events
client.on('transcript', (data) => {
  console.log(`[${data.speakerName}]: ${data.text}`);
  
  // Process real-time transcript
  // - Send to AI for sentiment analysis
  // - Display live captions
  // - Log for compliance
});
```

See the **rtms** skill for full RTMS documentation.

---

## Meeting SDK - AI Companion Controls

Control AI Companion features in embedded meetings.

### Web SDK

```javascript
// Check if AI Companion is available
const aiCompanionStatus = ZoomMtg.getAICompanionStatus();

// AI Companion features are controlled by meeting settings
// The SDK respects account/meeting-level AI Companion settings
```

### Native SDKs (Android/iOS/Desktop)

Use `InMeetingAICompanionController`:

```java
// Android example
InMeetingAICompanionController aiController = 
    ZoomSDK.getInstance().getInMeetingService().getInMeetingAICompanionController();

// Check AI Companion status
boolean isEnabled = aiController.isAICompanionEnabled();

// Get available features
AICompanionFeature[] features = aiController.getAvailableFeatures();
// Features: QUERY, SMART_SUMMARY, SMART_RECORDING
```

```swift
// iOS example
import MobileRTC

let aiController = MobileRTC.shared().getMeetingService()?.getInMeetingAICompanionController()

if let isEnabled = aiController?.isAICompanionEnabled() {
    print("AI Companion enabled: \(isEnabled)")
}
```

### Feature Constants

| Feature | Description |
|---------|-------------|
| `QUERY` | Ask AI Companion questions |
| `SMART_SUMMARY` | Meeting summary generation |
| `SMART_RECORDING` | Smart recording highlights |

---

## Conversation Archives API

Retrieve archived AI Companion panel conversations (added September 2025).

```javascript
// Get conversation archives
async function getConversationArchives(userId) {
  const response = await fetch(
    `https://api.zoom.us/v2/users/${userId}/conversation_archive`,
    {
      headers: { 'Authorization': `Bearer ${accessToken}` }
    }
  );
  
  return response.json();
}
```

---

## Common Integration Patterns

### Pattern 1: Post-Meeting Summary Pipeline

```javascript
// 1. Listen for meeting end
webhooks.on('meeting.ended', async (meeting) => {
  // 2. Wait for transcript to be ready (or use webhook)
  await delay(60000); // Processing time varies
  
  // 3. Fetch summary
  const summary = await getMeetingSummary(meeting.uuid);
  
  // 4. Store or distribute
  await saveSummaryToDatabase(summary);
  await sendSummaryToParticipants(meeting.participants, summary);
});
```
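
Because processing time varies, a fixed delay can fire before the summary exists. A minimal sketch of polling with capped exponential backoff instead, assuming your `fetchOnce` callback returns `null` while the summary is not ready. `pollUntilReady` and the default timings are hypothetical.

```javascript
const sleep = (ms) => new Promise(resolve => setTimeout(resolve, ms));

// Hypothetical helper: retries fetchOnce until it returns a non-null value.
// The default attempt count and delays are assumptions; tune them for your account.
async function pollUntilReady(
  fetchOnce,
  { attempts = 6, initialDelayMs = 30000, maxDelayMs = 300000, wait = sleep } = {}
) {
  let delayMs = initialDelayMs;

  for (let attempt = 1; attempt <= attempts; attempt++) {
    const result = await fetchOnce();
    if (result !== null) return result;

    // Double the wait after each miss, up to maxDelayMs; skip it after the last try
    if (attempt < attempts) {
      await wait(delayMs);
      delayMs = Math.min(delayMs * 2, maxDelayMs);
    }
  }

  throw new Error(`Not ready after ${attempts} attempts`);
}
```

Have `fetchOnce` return `null` only for "not ready yet" responses and throw on authentication or permission errors, so those fail immediately instead of being retried.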

### Pattern 2: Real-Time AI Processing

```javascript
// Using RTMS for live processing
rtmsClient.on('transcript', async (data) => {
  // Send to your AI service for analysis
  const sentiment = await analyzesentiment(data.text);
  const actionItems = await extractActionItems(data.text);
  
  // Update live dashboard
  updateDashboard({ sentiment, actionItems });
});
```
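
Calling an AI service on every transcript event can mean many requests, each with little context. A minimal sketch of batching consecutive fragments per speaker, assuming events carry the `speakerName` and `text` fields used in the RTMS example. `createTranscriptBatcher` and the 500-character threshold are hypothetical.

```javascript
// Hypothetical helper: merges consecutive fragments from the same speaker.
function createTranscriptBatcher(onBatch, maxChars = 500) { // Assumed threshold
  let current = null;

  // Emit whatever is buffered, then reset the buffer
  function flush() {
    if (!current) return;
    const batch = current;
    current = null;
    onBatch(batch);
  }

  function add({ speakerName, text }) {
    // A new speaker closes the previous batch
    if (current && current.speakerName !== speakerName) flush();

    current = current
      ? { speakerName, text: `${current.text} ${text}` }
      : { speakerName, text };

    // Long monologues are emitted once they reach the threshold
    if (current.text.length >= maxChars) flush();
  }

  return { add, flush };
}
```

Pass `add` as the transcript listener, run the analysis inside `onBatch`, and call `flush()` when the meeting ends so the last batch is not lost.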

### Pattern 3: Compliance Archival

```javascript
// Archive all AI-generated content
async function archiveMeetingAIContent(meetingId) {
  const [summary, transcript, archives] = await Promise.all([
    getMeetingSummary(meetingId),
    getMeetingTranscript(meetingId),
    getConversationArchives(meetingId)
  ]);
  
  await complianceStore.save({
    meetingId,
    summary,
    transcript,
    aiConversations: archives,
    archivedAt: new Date()
  });
}
```
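
`Promise.all` rejects as soon as one request rejects, so a single missing item (for example, a meeting with no recording) can block the whole archive. A minimal sketch using `Promise.allSettled` to keep what is available and record what failed. `collectAvailable` and its return shape are hypothetical.

```javascript
// Hypothetical helper: sources maps a label to a function that fetches that item.
async function collectAvailable(sources) {
  const names = Object.keys(sources);
  // The async wrapper turns synchronous throws into rejections
  const results = await Promise.allSettled(names.map(async name => sources[name]()));

  const content = {};
  const errors = {};
  results.forEach((result, i) => {
    if (result.status === 'fulfilled') {
      content[names[i]] = result.value;
    } else {
      errors[names[i]] = String(result.reason?.message ?? result.reason);
    }
  });

  return { content, errors };
}
```

Saving `errors` next to `content` leaves an audit trail of which items still need to be retried.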

---

## Required Scopes

| Scope | Description |
|-------|-------------|
| `meeting:read:admin` | Read meeting data including summaries |
| `recording:read:admin` | Access recordings and transcripts |
| `user:read:admin` | Read user data for archives |
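
A missing scope is easier to diagnose at startup than in the middle of a pipeline. A minimal sketch that compares the table above with the granted scopes, assuming the token response lists them as a space-separated `scope` string. `findMissingScopes` is hypothetical, and apps that use differently named scopes need their own list.

```javascript
const REQUIRED_SCOPES = [
  'meeting:read:admin',
  'recording:read:admin',
  'user:read:admin'
];

// Hypothetical helper: returns the required scopes that were not granted.
function findMissingScopes(grantedScopes, required = REQUIRED_SCOPES) {
  // Assumption: grantedScopes is a space-separated string
  const granted = new Set(grantedScopes.split(/\s+/).filter(Boolean));
  return required.filter(scope => !granted.has(scope));
}

console.log(findMissingScopes('meeting:read:admin recording:read:admin'));
// [ 'user:read:admin' ]
```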

---

## Limitations

| Limitation | Notes |
|------------|-------|
| AI Companion Panel | Most panel features are NOT available via API |
| Admin access | Some endpoints require an admin role |
| Processing time | Summaries and transcripts are not available immediately after the meeting ends |
| RTMS approval | Real-time access requires Zoom approval |
| Bot restrictions | Meeting SDK does NOT support bots (use RTMS) |

---

## Resources

- **AI Companion APIs**: https://developers.zoom.us/docs/api/ai-companion/
- **Meeting Summary API**: https://developers.zoom.us/docs/api/rest/reference/zoom-api/methods/#operation/meetingSummary
- **Cloud Recording API**: https://developers.zoom.us/docs/api/rest/reference/zoom-api/methods/#tag/Cloud-Recording
- **RTMS Documentation**: https://developers.zoom.us/docs/rtms/
