# AI Integration

Build real-time AI features for Zoom meetings, such as transcription, sentiment analysis, and summarization.

## Overview

Use Zoom Realtime Media Streams (RTMS) to feed meeting audio, video, and transcripts into AI/ML services for live transcription, sentiment analysis, meeting summarization, and automation.

## Skills Needed

- **rtms** - Primary (real-time media access)
- **zoom-meeting-sdk** (Linux) - For meeting bots

## AI Use Cases

| Use Case | Input | Output |
|----------|-------|--------|
| Transcription | Audio stream | Real-time text |
| Sentiment | Audio/transcript | Mood indicators |
| Summarization | Transcript | Meeting summary |
| Action items | Transcript | Task list |
| Translation | Audio/transcript | Translated text in the target languages |
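
The Input column determines which streams a feature depends on. A minimal sketch of that mapping, assuming "Audio/transcript" means either stream is enough; `ACCEPTED_INPUTS` and `availableUseCases` are hypothetical names, not part of any Zoom API:

```javascript
// Hypothetical lookup mirroring the table: any one listed input is sufficient
const ACCEPTED_INPUTS = {
  transcription: ['audio'],
  sentiment: ['audio', 'transcript'],
  summarization: ['transcript'],
  actionItems: ['transcript'],
  translation: ['audio', 'transcript']
};

// Hypothetical helper: list the use cases the enabled streams can support
function availableUseCases(enabledStreams) {
  const enabled = new Set(enabledStreams);
  return Object.keys(ACCEPTED_INPUTS).filter((useCase) =>
    ACCEPTED_INPUTS[useCase].some((input) => enabled.has(input))
  );
}

console.log(availableUseCases(['transcript']));
```

Under this reading, the transcript stream alone covers every use case except running your own transcription.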

## Architecture

```
AI Integration Architecture:
┌─────────────┐     ┌─────────────┐     ┌─────────────┐
│    Zoom     │────▶│   RTMS /    │────▶│  AI/ML      │
│   Meeting   │     │   Bot SDK   │     │  Pipeline   │
└─────────────┘     └─────────────┘     └─────────────┘
                           │
                    Audio/Video/Transcript
```
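
One way to keep the AI/ML pipeline independent of the media source is to wrap RTMS or the bot SDK in an event emitter. This is a sketch, assuming your wrapper emits `audio`, `video`, and `transcript` events; those event names and `connectPipeline` are hypothetical:

```javascript
const { EventEmitter } = require('events');

// Assumption: the source wrapper emits these three event names
const STREAM_KINDS = ['audio', 'video', 'transcript'];

// Hypothetical helper: fan each stream out to its list of processors
function connectPipeline(source, processors, onError = console.error) {
  for (const kind of STREAM_KINDS) {
    source.on(kind, (payload) => {
      for (const processor of processors[kind] ?? []) {
        try {
          processor(payload);
        } catch (err) {
          // A synchronous failure in one processor does not block the others
          onError(err);
        }
      }
    });
  }
}

// Usage with a stand-in source instead of a live meeting
const demoSource = new EventEmitter();
connectPipeline(demoSource, {
  transcript: [(segment) => console.log(segment.text)]
});
demoSource.emit('transcript', { text: 'Hello team' });
```

Async processors need their own `.catch()` handling, since `try/catch` here only covers synchronous errors.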

## Prerequisites

- RTMS access or Meeting SDK (Linux)
- AI/ML service (OpenAI, Azure, custom)
- Real-time processing infrastructure

## Common Tasks

### Setting Up RTMS for AI

```javascript
// 1. Configure RTMS app in Marketplace
// Enable: Audio stream, Video stream, Transcript stream

// 2. Handle webhook to get connection details
app.post('/webhook', (req, res) => {
  if (req.body.event === 'meeting.rtms_started') {
    const { server_urls, stream_id, signature } = req.body.payload;
    
    // Start AI processing pipeline
    aiPipeline.connect({
      url: server_urls[0],
      streamId: stream_id,
      signature: signature
    });
  }
  res.status(200).send();
});
```
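
The handler above accepts any POST request, so it is worth verifying that events come from Zoom before opening a stream. A minimal sketch, assuming Zoom's HMAC-SHA256 webhook scheme (`x-zm-signature` and `x-zm-request-timestamp` headers, plus the `endpoint.url_validation` challenge); check the current webhook docs before relying on it. The helper names are hypothetical:

```javascript
const crypto = require('crypto');

// Hex-encoded HMAC-SHA256 of a message
function hmacHex(secret, message) {
  return crypto.createHmac('sha256', secret).update(message).digest('hex');
}

// Hypothetical helper: JSON body to return for an endpoint.url_validation event
function buildValidationResponse(plainToken, secretToken) {
  return { plainToken, encryptedToken: hmacHex(secretToken, plainToken) };
}

// Hypothetical helper: check the signature header against the raw request body
// Assumption: the signed message has the form v0:{timestamp}:{body}
function isValidZoomRequest(headers, rawBody, secretToken) {
  const timestamp = headers['x-zm-request-timestamp'];
  const received = headers['x-zm-signature'];
  if (!timestamp || !received) return false;

  const expected = `v0=${hmacHex(secretToken, `v0:${timestamp}:${rawBody}`)}`;
  const a = Buffer.from(received);
  const b = Buffer.from(expected);
  // timingSafeEqual throws on unequal lengths, so compare lengths first
  return a.length === b.length && crypto.timingSafeEqual(a, b);
}
```

With Express, the `verify` option of `express.json()` exposes the raw body buffer, which avoids mismatches caused by re-serializing the parsed JSON.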

### Real-Time Transcription Pipeline

```javascript
// Option 1: Use Zoom's built-in transcript (via RTMS)
rtmsClient.on('transcript', (data) => {
  const { text, speaker_id, is_final } = data;
  if (is_final) {
    transcriptStore.append(speaker_id, text);
  }
});

// Option 2: Send audio to external STT (Whisper, Deepgram)
const deepgram = new Deepgram(DEEPGRAM_KEY);
const transcriber = deepgram.transcription.live({
  punctuate: true,
  interim_results: true,
  language: 'en-US'
});

rtmsClient.on('audio', (audioChunk) => {
  transcriber.send(audioChunk);
});

transcriber.on('transcriptReceived', (data) => {
  const transcript = data.channel.alternatives[0].transcript;
  processTranscript(transcript);
});
```
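
Option 1 relies on a `transcriptStore` that is not defined here. A minimal in-memory sketch, assuming segments arrive in order and are already final; the `TranscriptStore` class and its `toText()` method are hypothetical:

```javascript
// Hypothetical in-memory store; a real deployment would likely persist turns
class TranscriptStore {
  constructor() {
    this.turns = [];
  }

  // Merge consecutive segments from the same speaker into one turn
  append(speakerId, text) {
    const trimmed = text.trim();
    if (!trimmed) return;

    const last = this.turns[this.turns.length - 1];
    if (last && last.speakerId === speakerId) {
      last.text += ` ${trimmed}`;
    } else {
      this.turns.push({ speakerId, text: trimmed });
    }
  }

  // One line per turn, labeled by speaker
  toText() {
    return this.turns.map((t) => `${t.speakerId}: ${t.text}`).join('\n');
  }
}
```

Keeping speaker labels in `toText()` gives the model something to work with when it assigns owners to action items.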

### Sentiment Analysis Integration

```javascript
// Real-time sentiment on transcript segments
async function analyzeSentiment(text) {
  const response = await openai.chat.completions.create({
    model: 'gpt-4',
    messages: [{
      role: 'system',
      content: 'Analyze sentiment. Return JSON: {sentiment: "positive|negative|neutral", confidence: 0-1, emotions: []}'
    }, {
      role: 'user',
      content: text
    }],
    response_format: { type: 'json_object' }
  });
  
  return JSON.parse(response.choices[0].message.content);
}

// Track sentiment over time
class SentimentTracker {
  constructor() {
    this.history = [];
  }
  
  async process(transcript) {
    const sentiment = await analyzeSentiment(transcript);
    this.history.push({
      timestamp: Date.now(),
      text: transcript,
      ...sentiment
    });
    
    // Alert on negative sentiment
    if (sentiment.sentiment === 'negative' && sentiment.confidence > 0.8) {
      this.emit('alert', { type: 'negative_sentiment', data: sentiment });
    }
  }
  
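  // Aggregate sentiment over the meeting duration. One possible metric (assumption):
  // a confidence-weighted average from -1 (negative) to +1 (positive)
  getOverallSentiment() {
    const scores = { positive: 1, neutral: 0, negative: -1 };
    const totalWeight = this.history.reduce((sum, e) => sum + e.confidence, 0);
    if (totalWeight === 0) return 0;

    const weighted = this.history.reduce(
      (sum, e) => sum + (scores[e.sentiment] ?? 0) * e.confidence,
      0
    );
    return weighted / totalWeight;
  }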
}
```
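
JSON mode constrains the output to JSON but does not enforce the fields requested in the prompt, so a malformed reply could break the alert check. A defensive parsing sketch that could replace the bare `JSON.parse` call; `parseSentiment` and the neutral fallback are assumptions for illustration:

```javascript
const SENTIMENT_LABELS = new Set(['positive', 'negative', 'neutral']);

// Hypothetical helper: coerce model output into {sentiment, confidence, emotions}
function parseSentiment(content) {
  let raw = null;
  try {
    raw = JSON.parse(content);
  } catch {
    // Leave raw as null so the fallback below applies
  }

  const label = String(raw?.sentiment ?? '').toLowerCase();
  const confidence = Number(raw?.confidence);

  // Assumption: unusable output is treated as neutral with zero confidence
  if (!SENTIMENT_LABELS.has(label) || !Number.isFinite(confidence)) {
    return { sentiment: 'neutral', confidence: 0, emotions: [] };
  }

  return {
    sentiment: label,
    confidence: Math.min(1, Math.max(0, confidence)), // Clamp to [0, 1]
    emotions: Array.isArray(raw.emotions) ? raw.emotions : []
  };
}
```

A zero-confidence fallback stays below the 0.8 alert threshold, so bad replies never trigger an alert.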

### Meeting Summarization

```javascript
// Generate summary after meeting ends
async function generateMeetingSummary(fullTranscript) {
  const response = await openai.chat.completions.create({
    model: 'gpt-4',
    messages: [{
      role: 'system',
      content: `Summarize this meeting transcript. Include:
        1. Key discussion points
        2. Decisions made
        3. Action items with owners
        4. Follow-up needed`
    }, {
      role: 'user',
      content: fullTranscript
    }]
  });
  
  return response.choices[0].message.content;
}

// Extract action items
async function extractActionItems(transcript) {
  const response = await openai.chat.completions.create({
    model: 'gpt-4',
    messages: [{
      role: 'system',
      content: 'Extract action items as JSON array: [{task, owner, deadline}]'
    }, {
      role: 'user',
      content: transcript
    }],
    response_format: { type: 'json_object' }
  });
  
  return JSON.parse(response.choices[0].message.content);
}
```
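
A long meeting may not fit in a single request. One common workaround is map-reduce summarization: summarize chunks separately, then summarize the partial summaries. A sketch, assuming one speaker turn per line and using character count as a rough stand-in for tokens; the helper names and the 12,000-character default are hypothetical:

```javascript
// Hypothetical helper: split on line boundaries so speaker turns stay intact
// A single line longer than maxChars becomes its own oversized chunk
function chunkTranscript(transcript, maxChars) {
  const chunks = [];
  let current = '';
  for (const line of transcript.split('\n')) {
    if (current && current.length + 1 + line.length > maxChars) {
      chunks.push(current);
      current = line;
    } else {
      current = current ? `${current}\n${line}` : line;
    }
  }
  if (current) chunks.push(current);
  return chunks;
}

// Hypothetical helper: summarize is any async (text) => summary function
// Assumption: the joined partial summaries fit in one request
async function summarizeLongTranscript(transcript, summarize, maxChars = 12000) {
  const chunks = chunkTranscript(transcript, maxChars);
  if (chunks.length <= 1) return summarize(transcript);

  const partials = await Promise.all(chunks.map((chunk) => summarize(chunk)));
  return summarize(partials.join('\n\n'));
}
```

For example, `summarizeLongTranscript(fullTranscript, generateMeetingSummary)` reuses the summary function for both passes.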

### Latency Considerations

| Processing Type | Target Latency | Recommendation |
|-----------------|----------------|----------------|
| Live captions | < 500ms | Use streaming STT (Deepgram, AssemblyAI) |
| Sentiment | < 2s | Batch every 10-15 seconds |
| Summarization | Post-meeting | Process after meeting ends |
| Action items | < 5s | Process paragraph by paragraph |
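
The sentiment batching recommendation can be sketched as a time-window buffer that sends one request per window instead of one per segment. `TranscriptBatcher` is a hypothetical helper, and the injectable clock is an assumption added to make it easy to test:

```javascript
// Hypothetical helper: group transcript segments into time windows
class TranscriptBatcher {
  constructor(onBatch, windowMs = 10000, now = () => Date.now()) {
    this.onBatch = onBatch;
    this.windowMs = windowMs;
    this.now = now;
    this.buffer = [];
    this.windowStart = 0;
  }

  add(text) {
    // The first segment opens a new window
    if (this.buffer.length === 0) this.windowStart = this.now();
    this.buffer.push(text);
    if (this.now() - this.windowStart >= this.windowMs) this.flush();
  }

  // Emit whatever is buffered as one string and reset
  flush() {
    if (this.buffer.length === 0) return;
    const batch = this.buffer.join(' ');
    this.buffer = [];
    this.onBatch(batch);
  }
}
```

The window is only checked when a segment arrives, so call `flush()` when the meeting ends (or on a timer) to avoid leaving text behind during silence.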

### Example AI Pipeline Architecture

```
┌─────────────────────────────────────────────────────────┐
│                    RTMS WebSocket                       │
└─────────────┬───────────────┬───────────────┬───────────┘
              │               │               │
         Audio Stream    Video Stream    Transcript
              │               │               │
              ▼               ▼               ▼
      ┌───────────────┐ ┌──────────┐ ┌───────────────┐
      │ Speech-to-Text│ │Face/OCR  │ │ NLP Pipeline  │
      │ (Deepgram)    │ │Detection │ │ (OpenAI GPT)  │
      └───────┬───────┘ └────┬─────┘ └───────┬───────┘
              │              │               │
              ▼              ▼               ▼
      ┌─────────────────────────────────────────────────┐
      │              Results Aggregator                 │
      │  - Transcripts  - Sentiment  - Action Items     │
      └─────────────────────┬───────────────────────────┘
                            │
                            ▼
                    ┌───────────────┐
                    │   Storage /   │
                    │   Dashboard   │
                    └───────────────┘
```
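
Because the branches finish at different speeds, results can reach the aggregator out of order. A minimal sketch of the Results Aggregator box, assuming each result carries the timestamp of the media it describes; the class, result kinds, and `publish` callback are hypothetical:

```javascript
// Hypothetical aggregator: publish stands in for a storage write or dashboard push
class ResultsAggregator {
  constructor(publish) {
    this.publish = publish;
    this.results = new Map([
      ['transcripts', []],
      ['sentiment', []],
      ['actionItems', []]
    ]);
  }

  record(kind, timestamp, value) {
    const list = this.results.get(kind);
    if (!list) throw new Error(`Unknown result kind: ${kind}`);

    list.push({ timestamp, value });
    // Order by media time, not arrival time
    list.sort((a, b) => a.timestamp - b.timestamp);
    this.publish(this.snapshot());
  }

  snapshot() {
    const values = (kind) => this.results.get(kind).map((r) => r.value);
    const sentiment = values('sentiment');
    return {
      transcript: values('transcripts').join(' '),
      latestSentiment: sentiment[sentiment.length - 1] ?? null,
      actionItems: values('actionItems')
    };
  }
}
```

Re-sorting on every insert is simple and should be adequate for meeting-sized data; a busier pipeline could insert in order and publish deltas instead.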

## Resources

- **RTMS docs**: https://developers.zoom.us/docs/rtms/
- **Meeting SDK Linux**: https://developers.zoom.us/docs/meeting-sdk/linux/
- **Deepgram**: https://deepgram.com/
- **OpenAI API**: https://platform.openai.com/docs
