# APIs vs MCP Routing

Decide whether to route a request to Zoom APIs, Zoom MCP, or both.

## Overview

Zoom APIs and Zoom MCP are complementary:

- Zoom APIs are best for deterministic system integrations.
- Zoom MCP is best for AI-driven, tool-based workflows.
- Use both for enterprise AI systems that need a stable automation core and an adaptive AI layer.
- Zoom-hosted MCP servers are scoped by product, and access to them is governed by OAuth scopes.

## Decision Matrix

| Primary requirement | Route | Notes |
|---------------------|-------|-------|
| Deterministic automation, configuration, reporting, scheduled jobs, strict retry and error handling | **zoom-rest-api** | Direct control over requests, retries, and idempotency |
| AI interaction, dynamic tool discovery, AI Companion workflows, external AI interoperability | **zoom-mcp** | Agent chooses tools contextually through MCP |
| High-volume production automation plus AI assistant workflows | **zoom-rest-api + zoom-mcp** | Keep core actions in APIs; expose curated tool surfaces via MCP |
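
The matrix can be read as a small lookup from requirements to a route. This is a minimal sketch, assuming the request has already been labeled with requirement tags; the tag names and `choose_route` are hypothetical, and only the route names come from the table.

```python
# Hypothetical tags paraphrasing the first two rows of the matrix.
REST_SIGNALS = {"automation", "configuration", "reporting",
                "scheduled_jobs", "strict_retries"}
MCP_SIGNALS = {"ai_interaction", "tool_discovery",
               "ai_companion", "ai_interop"}


def choose_route(requirements: set[str]) -> str:
    """Return the route for a tagged request (hypothetical helper)."""
    route = []
    if requirements & REST_SIGNALS:
        route.append("zoom-rest-api")
    if requirements & MCP_SIGNALS:
        route.append("zoom-mcp")
    if not route:
        # No known signal: ask for clarification instead of guessing.
        raise ValueError("request has no recognized requirement")
    return " + ".join(route)


print(choose_route({"scheduled_jobs", "reporting"}))   # zoom-rest-api
print(choose_route({"automation", "ai_interaction"}))  # zoom-rest-api + zoom-mcp
```

The hybrid row needs no rule of its own here: it is the case where both sets of signals match.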

## Typical Routing Examples

| User request | Route |
|--------------|-------|
| "Create meetings nightly and sync metrics to BI" | **zoom-rest-api** |
| "Let my assistant search meeting content and fetch transcripts" | **zoom-mcp** |
| "Automate meeting lifecycle, then let agents answer questions from summaries" | **zoom-rest-api + zoom-mcp** |

## Chaining Patterns

### Pattern A: API-only deterministic backend

1. `zoom-oauth` for app authentication and the token lifecycle.
2. `zoom-rest-api` for create, read, update, and reporting endpoints.
3. `zoom-webhooks` for asynchronous event processing, if needed.
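
These three steps might look roughly like the sketch below: a cached token, a REST call with bounded exponential backoff, and a webhook signature check. `TokenCache`, `call_with_retries`, `verify_webhook`, the injected `fetch` and `send` callables, and the 60-second refresh margin are hypothetical. The `v0:{timestamp}:{body}` HMAC-SHA256 scheme is an assumption to confirm against `zoom-webhooks`.

```python
import hashlib
import hmac
import time
from typing import Any, Callable


class TokenCache:
    """Step 1 (hypothetical): reuse a token until shortly before it expires."""

    def __init__(self, fetch: Callable[[], tuple[str, int]], clock=time.time):
        self._fetch = fetch  # assumed to return (access_token, expires_in_seconds)
        self._clock = clock
        self._token = ""
        self._expires_at = 0.0

    def get(self) -> str:
        # Refresh 60 seconds early (assumed margin) to avoid mid-request expiry.
        if self._clock() >= self._expires_at - 60:
            self._token, expires_in = self._fetch()
            self._expires_at = self._clock() + expires_in
        return self._token


def call_with_retries(send: Callable[[str], tuple[int, Any]],
                      tokens: TokenCache,
                      attempts: int = 4,
                      sleep=time.sleep) -> Any:
    """Step 2 (hypothetical): retry on 429 and 5xx, fail fast on other errors."""
    for attempt in range(attempts):
        status, body = send(tokens.get())  # assumed to return (status, body)
        if status < 400:
            return body
        retryable = status == 429 or status >= 500
        if not retryable or attempt == attempts - 1:
            raise RuntimeError(f"request failed with HTTP {status}")
        sleep(2 ** attempt)  # waits 1s, 2s, 4s, ...


def verify_webhook(secret: str, timestamp: str, raw_body: str, signature: str) -> bool:
    """Step 3 (assumed scheme): compare against the expected v0 HMAC signature."""
    message = f"v0:{timestamp}:{raw_body}".encode()
    digest = hmac.new(secret.encode(), message, hashlib.sha256).hexdigest()
    return hmac.compare_digest(f"v0={digest}", signature)
```

A create call that returns a 5xx may still have succeeded, so check for the existing resource before retrying writes.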

### Pattern B: MCP-first AI tool workflows

1. `zoom-oauth` for the user OAuth token that the MCP server requires.
2. `zoom-mcp` for semantic meeting search, summaries, recordings and transcripts, and tool invocation.
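
To show how the two steps connect, this sketch builds (but does not send) the JSON-RPC requests an MCP client would use to discover and invoke tools, carrying the user token as a bearer header. `tools/list` and `tools/call` are standard MCP methods. `search_meetings` is one of the tools the main Zoom MCP server exposes. `MCP_URL` and both helper functions are hypothetical, and the `initialize` handshake is omitted.

```python
import itertools
import json
import urllib.request
from typing import Optional

MCP_URL = "https://mcp.example.com/mcp"  # placeholder, not a Zoom endpoint
_ids = itertools.count(1)  # JSON-RPC request ids


def mcp_request(token: str, method: str,
                params: Optional[dict] = None) -> urllib.request.Request:
    """Build a JSON-RPC 2.0 POST for the MCP endpoint (hypothetical helper)."""
    payload = {"jsonrpc": "2.0", "id": next(_ids), "method": method}
    if params is not None:
        payload["params"] = params
    return urllib.request.Request(
        MCP_URL,
        data=json.dumps(payload).encode(),
        method="POST",
        headers={
            "Authorization": f"Bearer {token}",
            "Content-Type": "application/json",
            # The server may answer with plain JSON or an SSE stream.
            "Accept": "application/json, text/event-stream",
        },
    )


def call_tool(token: str, advertised: list[dict], name: str,
              arguments: dict) -> urllib.request.Request:
    """Build a tools/call request only for a tool the server advertised."""
    if name not in {tool["name"] for tool in advertised}:
        raise LookupError(f"tool not advertised: {name}")
    return mcp_request(token, "tools/call", {"name": name, "arguments": arguments})


discover = mcp_request("USER_TOKEN", "tools/list")
tools = [{"name": "search_meetings"}]  # stand-in for a tools/list result
invoke = call_tool("USER_TOKEN", tools, "search_meetings", {})
```

Checking the name against the discovered list keeps the client from hard-coding tools that the server may not expose.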

### Pattern C: Hybrid enterprise AI architecture

1. `zoom-rest-api` handles provisioning, policy/configuration, and scheduled ingestion jobs.
2. `zoom-webhooks` or `zoom-websockets` handles event ingestion.
3. `zoom-mcp` exposes curated higher-level tools for AI Companion or external agents.
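
One way to picture this layering is that the scheduled job and the event handler write to shared state while the agent-facing tool only reads from it. This is a sketch with an in-memory store; `MeetingStore`, the three functions, and every field name (`id`, `topic`, `status`, `event_id`, `meeting_id`) are hypothetical and do not reflect Zoom payload schemas.

```python
from dataclasses import dataclass, field


@dataclass
class MeetingStore:
    """Hypothetical in-memory stand-in for a database."""
    meetings: dict[str, dict] = field(default_factory=dict)
    seen_events: set[str] = field(default_factory=set)


def ingest_scheduled(store: MeetingStore, rows: list[dict]) -> None:
    """Layer 1: upsert rows from a scheduled REST job; safe to rerun."""
    for row in rows:
        store.meetings.setdefault(row["id"], {}).update(row)


def ingest_event(store: MeetingStore, event: dict) -> bool:
    """Layer 2: apply an event once; return False for a duplicate delivery."""
    if event["event_id"] in store.seen_events:
        return False
    store.seen_events.add(event["event_id"])
    meeting = store.meetings.setdefault(event["meeting_id"], {"id": event["meeting_id"]})
    meeting["status"] = event["status"]
    return True


def find_meetings(store: MeetingStore, keyword: str) -> list[dict]:
    """Layer 3: curated read-only tool returning a fixed subset of fields."""
    return [
        {key: meeting.get(key) for key in ("id", "topic", "status")}
        for meeting in store.meetings.values()
        if keyword.lower() in meeting.get("topic", "").lower()
    ]
```

Because `find_meetings` returns new dictionaries with selected fields, an agent can query results without being able to change provisioning or policy state.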

## MCP Fit Checklist (FAQ-Aligned)

Use `zoom-mcp` when you are:

- Building custom tools for AI models.
- Creating data integration services for AI assistants.
- Developing specialized assistants that need tool discovery.
- Extending AI capabilities with external services via MCP.
- Building enterprise AI solutions that need interoperable agent tooling.

## MCP Client and Transport Constraints

- Clients connect to the remote Zoom MCP server over Streamable HTTP/SSE.
- Supported MCP clients typically include Claude and MCP-capable tooling in VS Code.
- A local stdio mode may be available depending on the client setup, but routing to remote Zoom MCP assumes HTTP/SSE transport.
- Endpoints are shared per instance or cluster; do not assume a dedicated endpoint is generated for each customer.
- MCP servers can be product-scoped (for example, Meetings, Team Chat, Whiteboard). Route by product when a product-scoped server is available.
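
Two of these constraints affect client code directly: the endpoint is chosen by product rather than by customer, and a Streamable HTTP reply can arrive as plain JSON or as an SSE stream. A minimal sketch, assuming a fully buffered response body; the URLs, product keys, and both helpers are hypothetical placeholders.

```python
import json
import re

# Placeholder URLs keyed by product; there is no per-customer component.
ENDPOINTS = {
    "meetings": "https://mcp.example.com/meetings",
    "team_chat": "https://mcp.example.com/team-chat",
    "whiteboard": "https://mcp.example.com/whiteboard",
}
DEFAULT_ENDPOINT = "https://mcp.example.com/mcp"  # assumed fallback


def endpoint_for(product: str) -> str:
    """Prefer a product-scoped server when one is configured."""
    return ENDPOINTS.get(product, DEFAULT_ENDPOINT)


def parse_mcp_response(content_type: str, body: str) -> list[dict]:
    """Return the JSON-RPC messages in a JSON or SSE response body."""
    media_type = content_type.split(";")[0].strip().lower()
    if media_type == "application/json":
        return [json.loads(body)]
    if media_type != "text/event-stream":
        raise ValueError(f"unexpected content type: {content_type}")

    messages, data = [], []
    # The last split element is text after the final newline, so drop it.
    for line in re.split(r"\r\n|\r|\n", body)[:-1]:
        if line.startswith("data:"):
            data.append(line[5:].removeprefix(" "))
        elif line == "":
            # A blank line ends the event; skip events with no payload.
            payload = "\n".join(data)
            if payload:
                messages.append(json.loads(payload))
            data = []
    return messages
```

In practice an MCP client library would normally handle this parsing, along with incremental streaming and reconnection.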

## Routing Guardrails

- Do not route deterministic backend automation to MCP only.
- Do not route AI-agent tool discovery tasks to REST only.
- Prefer hybrid routing when both deterministic backend operations and AI-driven interactions are required.
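
The guardrails can also serve as a check on a route that a person or agent has already proposed. A minimal sketch; `check_route`, its two boolean flags, and the message strings are hypothetical.

```python
def check_route(route: set[str], deterministic: bool, ai_tools: bool) -> list[str]:
    """Return guardrail violations for a proposed route (hypothetical helper)."""
    violations = []
    if deterministic and "zoom-rest-api" not in route:
        violations.append("deterministic automation needs zoom-rest-api")
    if ai_tools and "zoom-mcp" not in route:
        violations.append("agent tool discovery needs zoom-mcp")
    return violations


# An MCP-only route for a job that needs both capabilities fails one check.
print(check_route({"zoom-mcp"}, deterministic=True, ai_tools=True))
```

When both flags are set, only a route containing both skills passes, so this sketch treats the hybrid preference as a hard requirement.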

## Related Skills

- [zoom-rest-api](../../rest-api/SKILL.md)
- [zoom-mcp](../../zoom-mcp/SKILL.md)
- [zoom-oauth](../../oauth/SKILL.md)
- [zoom-webhooks](../../webhooks/SKILL.md)
- [zoom-websockets](../../websockets/SKILL.md)

## Source

- https://developers.zoom.us/docs/mcp/library/resources/apis-vs-mcp/
