# Backend Automation with Server-to-Server OAuth

Automate Zoom account operations using Server-to-Server (S2S) OAuth for machine-to-machine authentication.

## Scenario

You're building a backend service that needs to:
- Automatically create and manage meetings for your organization
- Generate meeting reports
- Provision and deprovision users
- Run without user interaction
- Call APIs with account-wide access

## Required Skills

1. **oauth** - S2S OAuth token management
2. **zoom-rest-api** - Account management endpoints

## Architecture

```
Cron Job / Backend Service
       ↓
   Token Cache (Redis)
       ↓
   Zoom APIs (account-wide access)
```
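
The flow above can be sketched as a small client: the job asks the cache for a token, fetches one on a miss, and calls Zoom with it. This is a minimal sketch, assuming hypothetical `cache`, `fetchToken`, and `send` dependencies that you supply (a `Map` works as `cache`; a Redis client needs a thin adapter). Expiry is left out, and treating a 401 as a stale token is an assumption.

```javascript
// Hypothetical wiring of the three layers in the diagram.
// `cache` needs get/set/delete; `send` resolves to an object with a `status` field.
function createZoomClient({ cache, fetchToken, send }) {
  const KEY = 'zoom_s2s_token';

  // Cache-aside lookup: only request a token on a miss
  async function getToken() {
    const cached = await cache.get(KEY);
    if (cached) return cached;
    const token = await fetchToken();
    await cache.set(KEY, token);
    return token;
  }

  return async function call(method, path, body) {
    let res = await send(method, path, body, await getToken());
    if (res.status === 401) {
      // Assumption: 401 means the cached token is stale, so drop it and retry once
      await cache.delete(KEY);
      res = await send(method, path, body, await getToken());
    }
    return res;
  };
}
```

Retrying only once keeps a revoked app or bad credentials from looping against the token endpoint.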

## Implementation

### 1. S2S OAuth Setup (oauth)

**Configure app in Zoom Marketplace:**
- App Type: Server-to-Server OAuth
- Add required scopes (`meeting:write:admin`, `user:write:admin`, `report:read:admin`), then activate the app so it can request tokens
- Get credentials: Account ID, Client ID, Client Secret
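
Checking this configuration at startup surfaces a missing credential or scope before the first job runs. A minimal sketch, reusing the environment variable names from the Docker setup; the helper names are hypothetical, and it assumes the token response lists granted scopes as a space-separated `scope` string.

```javascript
// Hypothetical helper: fail fast when a credential is not set
function loadZoomConfig(env = process.env) {
  const required = ['ZOOM_ACCOUNT_ID', 'ZOOM_CLIENT_ID', 'ZOOM_CLIENT_SECRET'];
  const missing = required.filter((name) => !env[name]);
  if (missing.length > 0) {
    throw new Error(`Missing environment variables: ${missing.join(', ')}`);
  }
  return {
    accountId: env.ZOOM_ACCOUNT_ID,
    clientId: env.ZOOM_CLIENT_ID,
    clientSecret: env.ZOOM_CLIENT_SECRET
  };
}

// Hypothetical helper: list needed scopes absent from the granted scope string
// Assumption: `grantedScope` is space-separated
function findMissingScopes(grantedScope, neededScopes) {
  const granted = new Set(grantedScope.split(/\s+/).filter(Boolean));
  return neededScopes.filter((scope) => !granted.has(scope));
}
```

Compare against the scope names your app actually shows in Marketplace, since they may differ from the list above.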

**See:** `oauth/concepts/oauth-flows.md#server-to-server-s2s-oauth`

### 2. Token Management with Redis (oauth)

```javascript
const redis = require('redis');
const client = redis.createClient();

async function getZoomToken() {
  // Check cache first
  let token = await client.get('zoom_s2s_token');
  
  if (!token) {
    // Request new token
    const response = await axios.post(
      'https://zoom.us/oauth/token',
      'grant_type=account_credentials&account_id=' + ACCOUNT_ID,
      {
        headers: {
          'Authorization': 'Basic ' + Buffer.from(`${CLIENT_ID}:${CLIENT_SECRET}`).toString('base64')
        }
      }
    );
    
    token = response.data.access_token;
    
    // Cache with TTL (10 second buffer before actual expiration)
    await client.setex('zoom_s2s_token', response.data.expires_in - 10, token);
  }
  
  return token;
}
```
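
When the cached token expires, concurrent callers all miss the cache and each request a new one. One way to avoid that is a single-flight wrapper that shares the in-progress promise. A minimal sketch; `singleFlight` is a hypothetical helper, not part of any Zoom or Redis library.

```javascript
// Hypothetical helper: concurrent calls share one in-flight invocation of `fn`
function singleFlight(fn) {
  let inFlight = null;
  return () => {
    if (!inFlight) {
      inFlight = Promise.resolve()
        .then(fn)
        .finally(() => {
          // Clear on success or failure so the next call starts fresh
          inFlight = null;
        });
    }
    return inFlight;
  };
}
```

Wrap the function once, e.g. `const getToken = singleFlight(getZoomToken)`. This only deduplicates within one process; multiple replicas would need a shared lock.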

**See:** `oauth/examples/s2s-oauth-redis.md`

### 3. Automated User Provisioning (zoom-rest-api)

```javascript
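const axios = require('axios');
const cron = require('node-cron'); // assumption: node-cron is the scheduler

// Assumes getZoomToken (step 2) and your own getNewUsersFromHR are in scope

// Daily cron job (midnight, server time) to sync users
cron.schedule('0 0 * * *', async () => {
  const newUsers = await getNewUsersFromHR();

  for (const user of newUsers) {
    try {
      // Look up the token per request so a long batch never uses an expired one
      const token = await getZoomToken();

      await axios.post(
        'https://api.zoom.us/v2/users',
        {
          action: 'create',
          user_info: {
            email: user.email,
            type: 1, // 1 = Basic
            first_name: user.firstName,
            last_name: user.lastName
          }
        },
        {
          headers: { Authorization: `Bearer ${token}` }
        }
      );
    } catch (error) {
      // Log and continue so one failure does not abort the rest of the batch
      console.error(`Failed to create ${user.email}`, error.response?.data ?? error.message);
    }
  }
});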
```
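
The job above only creates users. To cover deprovisioning as well, one approach is to diff the HR roster against the Zoom user list and act on the result. A minimal sketch; `planUserSync` and `protectedEmails` are hypothetical, and it assumes both lists expose an `email` field.

```javascript
// Hypothetical planner: computes changes without calling any API
// Assumption: email is the shared identifier between HR and Zoom
function planUserSync(hrUsers, zoomUsers, protectedEmails = []) {
  const normalize = (email) => email.trim().toLowerCase();
  const inHr = new Set(hrUsers.map((u) => normalize(u.email)));
  const inZoom = new Set(zoomUsers.map((u) => normalize(u.email)));
  const keep = new Set(protectedEmails.map(normalize));

  return {
    // In HR but not yet in Zoom
    toCreate: hrUsers.filter((u) => !inZoom.has(normalize(u.email))),
    // In Zoom but gone from HR, excluding service or owner accounts
    toRemove: zoomUsers.filter((u) => {
      const email = normalize(u.email);
      return !inHr.has(email) && !keep.has(email);
    })
  };
}
```

Separating the plan from the API calls lets you log or review `toRemove` before anything is deprovisioned.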

**Chain to:** `zoom-rest-api` for endpoint details

### 4. Meeting Reports (zoom-rest-api)

```javascript
// Generate weekly meeting reports
async function generateWeeklyReport() {
  const token = await getZoomToken();
  
  const response = await axios.get(
    'https://api.zoom.us/v2/report/users',
    {
      params: {
        from: startOfWeek(),
        to: endOfWeek()
      },
      headers: { Authorization: `Bearer ${token}` }
    }
  );
  
  return response.data.users;
}
```
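
`generateWeeklyReport()` returns one row per user, which usually needs rolling up before it is useful as a report. A minimal sketch; `summarizeReport` is hypothetical, and the `email`, `meetings`, and `meeting_minutes` fields are assumptions to confirm against the reporting endpoint's response.

```javascript
// Hypothetical roll-up of per-user report rows
// Assumption: rows carry `email`, `meetings`, and `meeting_minutes`
function summarizeReport(users, topN = 3) {
  const totals = users.reduce(
    (acc, u) => ({
      meetings: acc.meetings + (u.meetings ?? 0),
      minutes: acc.minutes + (u.meeting_minutes ?? 0)
    }),
    { meetings: 0, minutes: 0 }
  );

  // Sort a copy so the caller's array keeps its order
  const topHosts = [...users]
    .sort((a, b) => (b.meeting_minutes ?? 0) - (a.meeting_minutes ?? 0))
    .slice(0, topN)
    .map((u) => u.email);

  return { hosts: users.length, ...totals, topHosts };
}
```

Usage: `summarizeReport(await generateWeeklyReport())` inside the weekly job.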

**Chain to:** `zoom-rest-api` reporting endpoints

## Production Deployment

### Docker Setup (oauth)

```yaml
# docker-compose.yml
version: '3.8'
services:
  redis:
    image: redis:7-alpine
    
  automation-service:
    build: .
    environment:
      - ZOOM_ACCOUNT_ID=${ZOOM_ACCOUNT_ID}
      - ZOOM_CLIENT_ID=${ZOOM_CLIENT_ID}
      - ZOOM_CLIENT_SECRET=${ZOOM_CLIENT_SECRET}
      - REDIS_URL=redis://redis:6379
    depends_on:
      - redis
```
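
A running container does not prove the service can obtain a Zoom token. One option is a bounded startup check before scheduling jobs, so a bad deployment exits instead of failing at midnight. A minimal sketch; `waitUntilReady` and its defaults are hypothetical.

```javascript
// Hypothetical startup gate: retry `check` a fixed number of times, then give up
async function waitUntilReady(check, { attempts = 5, delayMs = 2000 } = {}) {
  let lastError;
  for (let i = 1; i <= attempts; i++) {
    try {
      return await check();
    } catch (error) {
      lastError = error;
      // No need to wait after the final attempt
      if (i < attempts) {
        await new Promise((resolve) => setTimeout(resolve, delayMs));
      }
    }
  }
  throw new Error(`Not ready after ${attempts} attempts: ${lastError.message}`);
}
```

Calling `await waitUntilReady(getZoomToken)` before `cron.schedule` exercises both the cache and the token path.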

**See:** `oauth/examples/s2s-oauth-redis.md#docker-deployment`

## Error Handling

### Token Errors (oauth)

```javascript
try {
  const token = await getZoomToken();
} catch (error) {
  if (error.response?.data?.error === 'invalid_client') {
    // Invalid credentials
    logger.error('Invalid Zoom credentials');
    alertOps('Zoom integration broken - check credentials');
  }
}
```
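
`invalid_client` is one of several ways a token request can fail, and not all of them need a human. A minimal sketch of sorting failures by action, assuming axios-style errors (`error.response`, `error.request`); `classifyTokenError` and its labels are hypothetical.

```javascript
// Hypothetical classifier for axios-style errors from the token request
function classifyTokenError(error) {
  const res = error.response;

  if (!res) {
    // A request with no response is a network problem; anything else is a local bug
    return error.request ? 'retry' : 'fail';
  }
  if (res.data?.error === 'invalid_client') return 'alert'; // bad credentials
  if (res.status === 429 || res.status >= 500) return 'retry'; // assumed transient
  return 'fail';
}
```

Only `alert` should page someone; `retry` can go through the backoff logic and `fail` can be logged and rethrown.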

**See:** `oauth/troubleshooting/common-errors.md`

### Rate Limiting (zoom-rest-api)

```javascript
// Implement retry logic for rate limits
const retryRequest = async (fn, retries = 3) => {
  for (let i = 0; i < retries; i++) {
    try {
      return await fn();
    } catch (error) {
      if (error.response?.status === 429) {
        // Rate limited - wait and retry
        await sleep(Math.pow(2, i) * 1000);
        continue;
      }
      throw error;
    }
  }
};
```
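
Fixed backoff ignores any wait time the server suggests, and it makes parallel workers retry in lockstep. A minimal sketch that prefers a `Retry-After` header and otherwise falls back to full jitter; `retryDelayMs` is hypothetical, and whether Zoom sends the header (and in which format) is an assumption to verify.

```javascript
// Hypothetical helper: milliseconds to wait before retry number `attempt` (0-based)
// Assumption: Retry-After, if present, is either seconds or a parseable date
function retryDelayMs(headers, attempt, now = Date.now(), random = Math.random) {
  const value = headers?.['retry-after'];

  if (value) {
    const seconds = Number(value);
    if (Number.isFinite(seconds)) return Math.max(0, seconds * 1000);

    const retryAt = Date.parse(value);
    if (!Number.isNaN(retryAt)) return Math.max(0, retryAt - now);
  }

  // Full jitter: a random delay between 0 and the exponential ceiling
  return Math.floor(random() * Math.pow(2, attempt) * 1000);
}
```

In the retry loop, `sleep(retryDelayMs(error.response.headers, i))` can stand in for the fixed delay. If the delay is very long, rescheduling the job is usually better than blocking on it.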

**Chain to:** `zoom-rest-api` for rate limit details

## Testing

```javascript
// Test S2S token acquisition
describe('S2S OAuth', () => {
  it('should get valid access token', async () => {
    const token = await getZoomToken();
    expect(token).toMatch(/^[A-Za-z0-9_-]+\.[A-Za-z0-9_-]+\.[A-Za-z0-9_-]+$/);
  });
  
  it('should cache token in Redis', async () => {
    await getZoomToken();
    const cached = await client.get('zoom_s2s_token');
    expect(cached).toBeTruthy();
  });
});
```
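
These tests hit Zoom and Redis directly, and they cannot easily exercise expiry. For offline unit tests, an in-memory stand-in with a controllable clock can replace the Redis client. A minimal sketch; `createFakeRedis` is hypothetical and covers only `get` and `setex` (the methods `getZoomToken()` calls).

```javascript
// Hypothetical test double: implements only get and setex, with an injectable clock
function createFakeRedis(now = () => Date.now()) {
  const store = new Map();
  return {
    async get(key) {
      const entry = store.get(key);
      // Missing or expired keys return null, as Redis clients report a miss
      if (!entry || entry.expiresAt <= now()) return null;
      return entry.value;
    },
    async setex(key, seconds, value) {
      store.set(key, { value, expiresAt: now() + seconds * 1000 });
      return 'OK';
    }
  };
}
```

Advance the injected clock past the TTL to check that `getZoomToken()` requests a new token; this assumes the client is injectable or mocked in your test setup.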

## Related Use Cases

- `meeting-automation.md` - Advanced meeting workflows
- `usage-reporting-analytics.md` - Account usage analytics
- `user-and-meeting-creation.md` - Bulk operations

## Skills Used

- **oauth** (primary) - S2S OAuth, token caching
- **zoom-rest-api** - Account management, reporting
- **webhooks** (optional) - Real-time event notifications
