# Collaborative Apps

Build real-time shared experiences across meeting participants.

## Overview

Collaborative Zoom Apps let multiple participants read and modify the same shared state at the same time, much like Google Docs inside a Zoom meeting. Examples include shared whiteboards, polls, text editors, and dashboards.

## Skills Needed

- **zoom-apps-sdk** (Collaborate Mode, App Communication) - Primary
- **oauth** - Authentication

## Synchronization Patterns

| Pattern | Technology | Best For | Complexity |
|---------|-----------|----------|------------|
| **SDK messaging** | `connect()` + `postMessage()` | Simple state (counters, toggles) | Low |
| **Server relay** | Socket.IO / WebSocket | Polls, games, dashboards | Medium |
| **CRDT sync** | Yjs + WebRTC | Text editors, whiteboards | High |

### Pattern 1: SDK Messaging (Simplest)

No server needed for state sync:

```javascript
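import zoomSdk from '@zoom/appssdk';

await zoomSdk.config({ capabilities: ['connect', 'postMessage', 'onMessage'], version: '0.16' });

// Receive state changes
zoomSdk.addEventListener('onMessage', (event) => {
  const data = JSON.parse(event.payload);
  applyChange(data); // app-defined state update
});

await zoomSdk.connect();

// Send a state change
await zoomSdk.postMessage({
  payload: JSON.stringify({ type: 'vote', option: 'A' })
});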
```
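
`applyChange` is left to your app. A minimal sketch of one way to write it, assuming a hypothetical state shape (`votes`) and a hypothetical `reduce` helper, neither of which comes from the SDK:

```javascript
// Hypothetical state shape: vote counts keyed by option
let state = { votes: new Map() };

// Hypothetical helper: returns the next state without mutating the previous one
function reduce(prev, message) {
  switch (message.type) {
    case 'vote': {
      const votes = new Map(prev.votes);
      votes.set(message.option, (votes.get(message.option) ?? 0) + 1);
      return { ...prev, votes };
    }
    default:
      return prev; // ignore unknown message types
  }
}

function applyChange(message) {
  state = reduce(state, message);
}

applyChange({ type: 'vote', option: 'A' });
applyChange({ type: 'vote', option: 'A' });
applyChange({ type: 'ping' });
console.log(state.votes.get('A')); // 2
```

Running local actions and incoming messages through the same reducer helps each app instance reach the same state from the same messages.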

### Pattern 2: Server Relay

Your backend is the source of truth:

```javascript
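import { io } from 'socket.io-client';
import zoomSdk from '@zoom/appssdk'; // assumes zoomSdk.config() has already run

const socket = io('https://your-server.com');
const { meetingUUID } = await zoomSdk.getMeetingUUID();
socket.emit('join', { room: meetingUUID }); // one room per meeting

// Render what the server broadcasts (renderApp is app-defined), send actions upstream
socket.on('state-update', (state) => renderApp(state));
socket.emit('action', { type: 'vote', option: 'A' });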
```
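
The matching backend has to track rooms, validate actions, and broadcast `state-update`. A transport-agnostic sketch, assuming in-memory storage and a two-option poll; `createRelay`, `broadcast`, and the client IDs are hypothetical names:

```javascript
// Hypothetical relay: broadcast(room, event, data) is supplied by the transport
function createRelay(broadcast) {
  const rooms = new Map();      // room -> authoritative state
  const membership = new Map(); // clientId -> room

  // Send a copy so later mutations do not alter already-sent updates
  const publish = (room) =>
    broadcast(room, 'state-update', { votes: { ...rooms.get(room).votes } });

  function join(clientId, { room }) {
    // Assumed initial state: a poll with options A and B
    if (!rooms.has(room)) rooms.set(room, { votes: { A: 0, B: 0 } });
    membership.set(clientId, room);
    publish(room); // late joiners receive the current state
  }

  function action(clientId, { type, option }) {
    const room = membership.get(clientId);
    const state = rooms.get(room);
    // Drop actions from unknown clients and invalid options
    if (!state || type !== 'vote') return;
    if (!Object.keys(state.votes).includes(option)) return;
    state.votes[option] += 1;
    publish(room);
  }

  return { join, action };
}

// Usage with a fake transport that records each broadcast
const sent = [];
const relay = createRelay((room, event, data) => sent.push({ room, event, data }));
relay.join('client-1', { room: 'meeting-1' });
relay.action('client-1', { type: 'vote', option: 'A' });
console.log(sent[1].data.votes.A); // 1
```

With a Socket.IO server, `broadcast` could be `io.to(room).emit(event, data)`, with `socket.join(room)` called in the `join` handler before `relay.join`.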

### Pattern 3: CRDT (Conflict-Free)

Best for concurrent editing (text, drawings):

```javascript
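import * as Y from 'yjs';
import { WebrtcProvider } from 'y-webrtc';
import zoomSdk from '@zoom/appssdk'; // assumes zoomSdk.config() has already run

const { meetingUUID } = await zoomSdk.getMeetingUUID();
const ydoc = new Y.Doc();
const provider = new WebrtcProvider(meetingUUID, ydoc); // room name = meeting UUID

// Edits to shared types sync to peers and merge automatically ('editor' is an example key)
const ytext = ydoc.getText('editor');
ytext.insert(0, 'Hello');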
```
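
To see why no central authority is needed, here is a sketch of a much simpler CRDT, a grow-only counter (G-Counter). It is not the algorithm Yjs uses for text; the function names and replica IDs are hypothetical:

```javascript
// G-Counter sketch: each replica only increments its own slot
function increment(counter, replicaId) {
  return { ...counter, [replicaId]: (counter[replicaId] ?? 0) + 1 };
}

// Merge keeps the per-replica maximum, so order and repeats do not matter
function merge(a, b) {
  const merged = { ...a };
  for (const [id, count] of Object.entries(b)) {
    merged[id] = Math.max(merged[id] ?? 0, count);
  }
  return merged;
}

// The counter's value is the sum of all slots
function value(counter) {
  return Object.values(counter).reduce((sum, count) => sum + count, 0);
}

// Two hypothetical participants update concurrently
const alice = increment(increment({}, 'alice'), 'alice');
const bob = increment({}, 'bob');

console.log(value(merge(alice, bob)));             // 3
console.log(value(merge(bob, alice)));             // 3
console.log(value(merge(merge(alice, bob), bob))); // 3
```

Because `merge` is commutative, associative, and idempotent, peers converge even when updates arrive out of order or more than once.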

## Meeting UUID as Room ID

Use the `meetingUUID` returned by `getMeetingUUID()` as the room identifier for state synchronization:

```javascript
const { meetingUUID } = await zoomSdk.getMeetingUUID();
// Same UUID for all participants in the same meeting/room
// Different UUID in breakout rooms
```
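
Since breakout rooms get their own UUID, the app has to decide whether state is per room or meeting-wide. A minimal sketch, using `meetingUUID` from `getMeetingUUID()` and `parentUUID` from `getMeetingContext()` (null in the main room, set in breakout rooms); `roomId`, the `scope` values, and the `my-app:` prefix are hypothetical:

```javascript
// Hypothetical helper. parentUUID is null in the main room, set in breakout rooms.
function roomId({ meetingUUID, parentUUID }, scope = 'room') {
  // 'meeting' shares state across rooms; 'room' isolates each breakout room
  const uuid = scope === 'meeting' ? (parentUUID ?? meetingUUID) : meetingUUID;
  return `my-app:${uuid}`; // prefix keeps this app's rooms in their own namespace
}

// Sample values standing in for meetingUUID from getMeetingUUID() and parentUUID from getMeetingContext()
const mainRoom = { meetingUUID: 'main-uuid', parentUUID: null };
const breakout = { meetingUUID: 'breakout-uuid', parentUUID: 'main-uuid' };

console.log(roomId(breakout));            // my-app:breakout-uuid
console.log(roomId(breakout, 'meeting')); // my-app:main-uuid
console.log(roomId(mainRoom, 'meeting')); // my-app:main-uuid
```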

## Detailed Guides

- **[Collaborate Mode Example](../../zoom-apps-sdk/examples/collaborate-mode.md)** - Complete implementation
- **[App Communication](../../zoom-apps-sdk/examples/app-communication.md)** - Instance messaging
- **[Breakout Rooms](../../zoom-apps-sdk/examples/breakout-rooms.md)** - Cross-room state sync
- **[Sample App](https://github.com/zoom/zoomapps-texteditor-vuejs)** - zoom/zoomapps-texteditor-vuejs

## Skill Chain

```
zoom-apps-sdk (Collaborate + Communication)  -->  oauth (authorization)
```
