# Contact Center App Lifecycle and Context Switching

Build a Contact Center app that survives engagement switching without losing in-progress work.

## Skills Needed

- `contact-center`
- `zoom-apps-sdk`
- `zoom-oauth` (if backend identity mapping is required)

## Problem

Agents can switch between active engagements, and your app instance may remain alive while the visible context changes. If state is global rather than engagement-scoped, work entered for one engagement can overwrite or appear under another, which corrupts data and frustrates agents.
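
A minimal sketch of the difference, assuming a draft is a single string of notes. The class names, engagement IDs, and `simulateSwitch` helper are hypothetical and are not part of the Zoom SDK.

```typescript
// Hypothetical interface: the draft is assumed to be one string of notes.
interface DraftStore {
  write(engagementId: string, notes: string): void;
  read(engagementId: string): string;
}

// Global state: the engagement ID is ignored, so every write replaces the last.
class GlobalDraftStore implements DraftStore {
  private notes = "";
  write(_engagementId: string, notes: string): void {
    this.notes = notes;
  }
  read(_engagementId: string): string {
    return this.notes;
  }
}

// Engagement-scoped state: each engagement ID gets its own entry.
class ScopedDraftStore implements DraftStore {
  private drafts = new Map<string, string>();
  write(engagementId: string, notes: string): void {
    this.drafts.set(engagementId, notes);
  }
  read(engagementId: string): string {
    return this.drafts.get(engagementId) ?? "";
  }
}

// Hypothetical scenario: type in A, switch to B and type, then return to A.
function simulateSwitch(store: DraftStore): string {
  store.write("eng-a", "notes for A");
  store.write("eng-b", "notes for B");
  return store.read("eng-a");
}

console.log(simulateSwitch(new GlobalDraftStore())); // prints "notes for B"
console.log(simulateSwitch(new ScopedDraftStore())); // prints "notes for A"
```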

## Recommended Pattern

1. Configure the SDK with the engagement capabilities the app needs.
2. Query the initial engagement context and status.
3. Subscribe to engagement context and status change events before accepting user input.
4. Store drafts and workflow state keyed by `engagementId`.
5. On a context switch, load the state of the target engagement.
6. When an engagement reaches its end state, finalize or clear the data for that engagement only.
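
The six steps can be sketched as follows, assuming the SDK is wrapped in a thin adapter. `EngagementHost`, its method names, and the state shape are all hypothetical; map them to the actual `zoom-apps-sdk` calls and payloads in your adapter.

```typescript
// Engagement status; this sketch only acts on "end".
type EngagementStatus = string;

// Hypothetical adapter around the SDK; these are not real SDK method names.
interface EngagementHost {
  configure(capabilities: string[]): Promise<void>;
  getContext(): Promise<{ engagementId: string }>;
  getStatus(engagementId: string): Promise<EngagementStatus>;
  onContextChange(handler: (engagementId: string) => void): void;
  onStatusChange(handler: (engagementId: string, next: EngagementStatus) => void): void;
}

// Hypothetical per-engagement state.
interface EngagementState {
  draft: string;
  workflowStep: number;
}

// Step 4: drafts and workflow state keyed by engagementId.
class EngagementStore {
  private states = new Map<string, EngagementState>();

  // Returns existing state, or creates empty state on first sight of the ID.
  load(engagementId: string): EngagementState {
    let state = this.states.get(engagementId);
    if (!state) {
      state = { draft: "", workflowStep: 0 };
      this.states.set(engagementId, state);
    }
    return state;
  }

  // Removes one engagement and returns its last state, if any.
  remove(engagementId: string): EngagementState | undefined {
    const state = this.states.get(engagementId);
    this.states.delete(engagementId);
    return state;
  }
}

async function startApp(
  host: EngagementHost,
  render: (engagementId: string, state: EngagementState) => void,
  finalize: (engagementId: string, state: EngagementState) => void,
): Promise<EngagementStore> {
  const store = new EngagementStore();

  // Step 1: engagement capabilities.
  await host.configure([
    "getEngagementContext",
    "getEngagementStatus",
    "onEngagementContextChange",
    "onEngagementStatusChange",
  ]);

  // Step 2: initial context and status.
  const { engagementId } = await host.getContext();
  const initialStatus = await host.getStatus(engagementId);

  // Steps 3 and 5: on a context switch, load the target engagement's state.
  host.onContextChange((id) => render(id, store.load(id)));

  // Steps 3 and 6: only an end status removes state.
  host.onStatusChange((id, next) => {
    if (next !== "end") return;
    const finalState = store.remove(id);
    if (finalState) finalize(id, finalState);
  });

  // First render happens after both subscriptions are in place.
  if (initialStatus !== "end") render(engagementId, store.load(engagementId));
  return store;
}
```

If events can fire while the initial queries are still in flight, this ordering could miss one. Subscribing before querying, or re-querying after subscribing, narrows that gap.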

## Failure Modes To Avoid

- Sharing a single draft object across all engagements.
- Subscribing to events late, after user interaction has started.
- Hard-clearing state on a tab switch instead of when the engagement ends.
- Assuming visibility equals process lifetime (a hidden app instance may still be running).
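
One way to keep cleanup separate from visibility is to route both through a single reducer where only an end event deletes data. This is a sketch; the `AppEvent` kinds and `reduceDrafts` are hypothetical names, and it assumes your app translates SDK and visibility signals into these events.

```typescript
// Hypothetical app-level events, not SDK event names.
type AppEvent =
  | { kind: "edited"; engagementId: string; text: string }
  | { kind: "hidden"; engagementId: string }
  | { kind: "shown"; engagementId: string }
  | { kind: "ended"; engagementId: string };

type Drafts = ReadonlyMap<string, string>;

function reduceDrafts(drafts: Drafts, e: AppEvent): Drafts {
  switch (e.kind) {
    case "edited":
      // Copy, then update only the engagement that was edited.
      return new Map(drafts).set(e.engagementId, e.text);
    case "hidden":
    case "shown":
      // Visibility changes leave every draft untouched.
      return drafts;
    case "ended": {
      // The end event is the only path that deletes data.
      const next = new Map(drafts);
      next.delete(e.engagementId);
      return next;
    }
  }
}

// Hypothetical sequence: A is hidden while B is handled through to its end.
const sequence: AppEvent[] = [
  { kind: "edited", engagementId: "eng-a", text: "notes for A" },
  { kind: "hidden", engagementId: "eng-a" },
  { kind: "edited", engagementId: "eng-b", text: "notes for B" },
  { kind: "ended", engagementId: "eng-b" },
  { kind: "shown", engagementId: "eng-a" },
];

const finalDrafts = sequence.reduce<Drafts>(reduceDrafts, new Map<string, string>());
console.log(finalDrafts.get("eng-a")); // prints "notes for A"
console.log(finalDrafts.has("eng-b")); // prints false
```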

## Implementation References

- `../../contact-center/web/examples/app-context-and-state.md`
- `../../contact-center/concepts/architecture-and-lifecycle.md`
- `../../contact-center/RUNBOOK.md`

