# Contact Center Integration

Build support and engagement workflows with Zoom Contact Center across app, web, and mobile surfaces.

## Skills Needed

- `contact-center` (primary)
- `zoom-apps-sdk` (for Contact Center apps in Zoom client)
- `zoom-rest-api` (for Contact Center API automation)
- `zoom-oauth` (for authorization patterns)

## Choose the Surface

1. Contact Center app in the Zoom client:
   - Use engagement APIs/events and key state by `engagementId`.
2. Website embed:
   - Use campaign/web SDK scripts, and gate SDK calls until the script reports it is ready.
3. Native mobile:
   - Follow the Android/iOS SDK service lifecycle patterns.
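
For the website embed, readiness gating means holding back SDK calls until the script has loaded. A minimal sketch, assuming the web SDK gives you some callback or event when it is ready; `ReadinessGate` and its methods are hypothetical names, not part of any Zoom SDK.

```typescript
// Hypothetical helper (not a Zoom API): defers actions until the SDK is ready.
class ReadinessGate {
  private ready = false;
  private pending: Array<() => void> = [];

  // Runs the action now if the gate is open, otherwise queues it.
  whenReady(action: () => void): void {
    if (this.ready) {
      action();
    } else {
      this.pending.push(action);
    }
  }

  // Opens the gate and runs queued actions in arrival order.
  // Repeated calls are ignored, so a duplicate ready signal is harmless.
  markReady(): void {
    if (this.ready) return;
    this.ready = true;
    const queued = this.pending;
    this.pending = [];
    for (const action of queued) {
      action();
    }
  }
}

// Usage: a click that arrives before the script loads is queued, not lost.
const gate = new ReadinessGate();
gate.whenReady(() => console.log("open chat")); // stand-in for a real SDK call
gate.markReady(); // assumption: called from the SDK's ready callback
```

Routing every UI handler through `whenReady` keeps the load-order check in one place instead of scattering it across buttons.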

## Core Architecture

1. Initialize context and identity.
2. Start the channel service (chat, video, Zoom Virtual Agent (ZVA), or scheduled callback).
3. Handle engagement events and context switches.
4. Persist engagement-scoped workflow state.
5. End and clean up channel services.
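
The five steps above can be sketched as a small controller keyed by `engagementId`. This is a sketch under assumptions: the event shapes, `ChannelService`, `EngagementController`, and the `step` field are hypothetical stand-ins for whatever your surface's SDK exposes, and an in-memory `Map` stands in for real persistence.

```typescript
// All types below are hypothetical; map them onto your SDK's real events.
type Channel = "chat" | "video" | "zva" | "scheduledCallback";

interface ChannelService {
  start(): void;
  stop(): void;
}

type EngagementEvent =
  | { type: "started"; engagementId: string; channel: Channel }
  | { type: "switched"; engagementId: string }
  | { type: "ended"; engagementId: string };

type ServiceFactory = (channel: Channel, userId: string) => ChannelService;

class EngagementController {
  private readonly userId: string;
  private readonly createService: ServiceFactory;
  private readonly services = new Map<string, ChannelService>();
  private readonly steps = new Map<string, string>(); // assumption: in-memory store
  private activeId: string | null = null;

  // Step 1: capture identity and the means to create channel services.
  constructor(userId: string, createService: ServiceFactory) {
    this.userId = userId;
    this.createService = createService;
  }

  // Step 3: react to engagement events and context switches.
  handle(event: EngagementEvent): void {
    const id = event.engagementId;
    switch (event.type) {
      case "started": {
        // Step 2: start one service per engagement; skip duplicate starts.
        if (!this.services.has(id)) {
          const service = this.createService(event.channel, this.userId);
          service.start();
          this.services.set(id, service);
        }
        this.activeId = id;
        break;
      }
      case "switched":
        // Only switch to engagements that are still running.
        if (this.services.has(id)) this.activeId = id;
        break;
      case "ended":
        // Step 5: stop and release the service; saved state is kept.
        this.services.get(id)?.stop();
        this.services.delete(id);
        if (this.activeId === id) this.activeId = null;
        break;
    }
  }

  // Step 4: write workflow state against the active engagement only.
  saveStep(step: string): void {
    if (this.activeId === null) throw new Error("no active engagement");
    this.steps.set(this.activeId, step);
  }

  stepFor(engagementId: string): string | undefined {
    return this.steps.get(engagementId);
  }

  activeEngagementId(): string | null {
    return this.activeId;
  }
}
```

Because state is stored per `engagementId` rather than in a single global, a context switch changes which entry is active without overwriting another engagement's progress.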

## High-Value Use Cases

- Agent notes app keyed by engagement.
- CRM integration with Smart Embed events.
- Campaign-driven routing to chat/video channels.
- Native app rejoin flow for dropped video sessions.
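
The rejoin use case needs a rule for when to retry and when to stop. One possible policy, sketched here as bounded exponential backoff: the disconnect reasons, `decideRejoin`, and the default limits are all assumptions rather than SDK behavior, and a native app would express the same logic in Kotlin or Swift.

```typescript
// Hypothetical reasons; map them from whatever your SDK reports on disconnect.
type DisconnectReason = "network" | "endedByAgent" | "endedByUser";

type RejoinDecision =
  | { action: "rejoin"; engagementId: string; delayMs: number }
  | { action: "giveUp" };

// Hypothetical policy. `attempt` is the number of rejoins already tried.
function decideRejoin(
  engagementId: string,
  reason: DisconnectReason,
  attempt: number,
  maxAttempts = 3, // assumed limit
  baseDelayMs = 1000, // assumed starting delay
): RejoinDecision {
  // A deliberate hang-up is not a dropped session, so never rejoin it.
  if (reason !== "network") return { action: "giveUp" };
  // Stop once the retry budget is spent.
  if (attempt >= maxAttempts) return { action: "giveUp" };
  // Double the wait on each attempt and target the same engagement.
  return {
    action: "rejoin",
    engagementId,
    delayMs: baseDelayMs * 2 ** attempt,
  };
}
```

Keeping the decision a pure function separates it from timers and SDK calls, so the retry policy can be tested without a live video session.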

## Where to Go Next

- `../../contact-center/SKILL.md`
- `../../contact-center/RUNBOOK.md`
