# Custom Meeting UI (Web)

Build a custom video user interface around a real Zoom meeting in a web application.

## Correct Skill Path

- Primary skill: [../../meeting-sdk/web/component-view/SKILL.md](../../meeting-sdk/web/component-view/SKILL.md)
- Supporting auth guidance: [../../oauth/SKILL.md](../../oauth/SKILL.md)

Do not route this use case to Video SDK unless the user is building a custom session product
that does not involve Zoom meetings.

## Why Component View

Use Meeting SDK Component View when:
- the app must join a real Zoom meeting
- the meeting should render inside your page layout
- you need custom placement and styling around the Zoom meeting UI
- you still want Zoom meeting semantics such as real meeting join/start behavior

Do not use Video SDK when:
- the requirement is specifically a Zoom meeting
- the user expects Meeting SDK auth, meeting numbers, passwords, ZAK/OBF rules, or webinar behavior
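
These routing rules can be sketched as a small decision function. The function name, the
requirement tags, and the returned route labels are all hypothetical and exist only to make the
precedence explicit.

```javascript
// Hypothetical tags for the meeting-specific requirements listed above.
const MEETING_SIGNALS = new Set([
  'zoom_meeting',
  'meeting_sdk_auth',
  'meeting_number',
  'password',
  'zak',
  'obf',
  'webinar',
]);

// Hypothetical helper: picks a route from a list of requirement tags.
function pickSdkRoute(requirements) {
  // Any meeting-specific requirement wins, even if a custom session is also mentioned.
  if (requirements.some((tag) => MEETING_SIGNALS.has(tag))) {
    return 'meeting-sdk-component-view';
  }
  // Video SDK applies only to an explicit non-meeting custom session product.
  if (requirements.includes('custom_session')) {
    return 'video-sdk';
  }
  // Otherwise stay on the default route for this use case.
  return 'meeting-sdk-component-view';
}
```

Component View is the default here, so Video SDK is chosen only when it is explicitly called for
and no meeting requirement contradicts it.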

## Minimal Architecture

```text
Browser UI
  -> fetch signature from backend
  -> ZoomMtgEmbedded.createClient()
  -> client.init({ zoomAppRoot })
  -> client.join({ signature, sdkKey, meetingNumber, userName, password })
```

## Minimal Flow

1. Create a backend signature endpoint so the SDK secret never reaches the browser.
2. In the browser, create one `ZoomMtgEmbedded` client instance.
3. Initialize it with a DOM container that already exists on the page.
4. Join using the backend-generated signature plus the meeting number, user name, and password.
5. Catch init and join errors and surface them explicitly in UI state.
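
Step 1 might look like the following minimal Node.js sketch, which returns the
`{ signature, sdkKey }` shape the browser expects from `/api/signature`. The signature
is an HS256 JWT with the claims `sdkKey`, `mn`, `role`, `iat`, `exp` and `tokenExp` and
a two-hour lifetime. The function names and error strings are hypothetical.

```javascript
const crypto = require('node:crypto');
const http = require('node:http');

// Encode a JSON value as one base64url JWT segment.
const encodeSegment = (value) =>
  Buffer.from(JSON.stringify(value)).toString('base64url');

// Hypothetical helper: builds an HS256 JWT signed with the SDK secret.
function createMeetingSignature({ sdkKey, sdkSecret, meetingNumber, role, now = Date.now() }) {
  const iat = Math.floor(now / 1000) - 30; // backdate slightly to tolerate clock skew
  const exp = iat + 2 * 60 * 60; // lifetime: two hours

  const payload = {
    sdkKey,
    mn: String(meetingNumber),
    role,
    iat,
    exp,
    tokenExp: exp,
  };

  const unsigned = `${encodeSegment({ alg: 'HS256', typ: 'JWT' })}.${encodeSegment(payload)}`;
  const mac = crypto.createHmac('sha256', sdkSecret).update(unsigned).digest('base64url');
  return `${unsigned}.${mac}`;
}

// Hypothetical helper: an HTTP server exposing POST /api/signature (not yet listening).
function createSignatureServer({ sdkKey, sdkSecret }) {
  return http.createServer((req, res) => {
    const send = (status, body) => {
      res.writeHead(status, { 'Content-Type': 'application/json' });
      res.end(JSON.stringify(body));
    };

    if (req.method !== 'POST' || req.url !== '/api/signature') {
      return send(404, { error: 'not_found' });
    }

    let raw = '';
    req.on('data', (chunk) => {
      raw += chunk;
    });
    req.on('end', () => {
      let meetingNumber;
      try {
        ({ meetingNumber } = JSON.parse(raw));
      } catch {
        return send(400, { error: 'invalid_json' });
      }
      if (!/^\d+$/.test(String(meetingNumber))) {
        return send(400, { error: 'invalid_meeting_number' });
      }
      // Ignore any client-supplied role and always sign as a participant (role 0).
      const signature = createMeetingSignature({ sdkKey, sdkSecret, meetingNumber, role: 0 });
      send(200, { signature, sdkKey });
    });
  });
}
```

Call `.listen(port)` on the returned server, passing credentials loaded from server-side
configuration. The sketch fixes the role on the server so a browser cannot request a host
signature; a production endpoint would also authenticate the caller and limit the body size.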

## Minimal Example

```javascript
import ZoomMtgEmbedded from '@zoom/meetingsdk/embedded';

const client = ZoomMtgEmbedded.createClient();

export async function joinEmbeddedMeeting({
  meetingNumber,
  userName,
  password,
}) {
  const res = await fetch('/api/signature', {
    method: 'POST',
    headers: { 'Content-Type': 'application/json' },
    body: JSON.stringify({ meetingNumber, role: 0 }),
  });

  if (!res.ok) {
    throw new Error(`signature_fetch_failed:${res.status}`);
  }

  const { signature, sdkKey } = await res.json();

  await client.init({
    zoomAppRoot: document.getElementById('meetingSDKElement'),
    language: 'en-US',
    patchJsMedia: true,
    leaveOnPageUnload: true,
  });

  await client.join({
    signature,
    sdkKey,
    meetingNumber,
    userName,
    password,
  });
}
```
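
`joinEmbeddedMeeting` lets failures propagate, so the caller still has to cover step 5 of the
flow. One way to do that is the wrapper sketched here. The wrapper name, the state shape, and the
`setState` callback are hypothetical.

```javascript
// Hypothetical wrapper: runs a join function and reports each phase to the UI.
async function joinWithUiState(join, params, setState) {
  setState({ status: 'joining', error: null });
  try {
    await join(params);
    setState({ status: 'joined', error: null });
  } catch (err) {
    const message = err?.message ?? String(err);
    setState({ status: 'error', error: message });
  }
}
```

For example, call `joinWithUiState(joinEmbeddedMeeting, { meetingNumber, userName, password }, setState)`
from the join button handler. Passing the join function as an argument keeps the state handling
testable without loading the SDK.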

## Common Failure Points

- Wrong route: using Video SDK instead of Meeting SDK Component View
- Missing backend signature generation
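- Wrong password field name: Component View uses `password`, while `passWord` belongs to Client View
- Missing OBF or ZAK token when joining meetings hosted outside the app's account
- Missing cross-origin isolation headers (`Cross-Origin-Opener-Policy` and `Cross-Origin-Embedder-Policy`), without which `SharedArrayBuffer` and the advanced web meeting features that depend on it are unavailable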
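
Several of these failures can be detected before calling `client.join`. The preflight check here
is a minimal sketch: the function name, option names, and problem codes are hypothetical, and the
`zak` and `obfToken` field names are assumptions to confirm against the SDK version in use. It
reads the browser's standard `crossOriginIsolated` flag, which gates `SharedArrayBuffer`.

```javascript
// Hypothetical preflight check: returns a list of problem codes (empty when none are found).
function findJoinProblems(
  params,
  { externalMeeting = false, isolated = globalThis.crossOriginIsolated } = {},
) {
  const problems = [];

  if (!params.signature) {
    problems.push('missing_signature');
  }
  // Catch the wrong casing of the password field.
  if ('passWord' in params) {
    problems.push('use_password_not_passWord');
  }
  // Assumed field names for the ZAK and OBF tokens.
  if (externalMeeting && !params.zak && !params.obfToken) {
    problems.push('missing_zak_or_obf');
  }
  // False or undefined when the page was not served with cross-origin isolation headers.
  if (!isolated) {
    problems.push('not_cross_origin_isolated');
  }

  return problems;
}
```

A page becomes cross-origin isolated when served with `Cross-Origin-Opener-Policy: same-origin`
and `Cross-Origin-Embedder-Policy: require-corp`. If the app does not need the features that rely
on `SharedArrayBuffer`, treat `not_cross_origin_isolated` as a warning rather than a blocker.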

## References

- [../../meeting-sdk/web/SKILL.md](../../meeting-sdk/web/SKILL.md)
- [../../meeting-sdk/web/component-view/SKILL.md](../../meeting-sdk/web/component-view/SKILL.md)
- [../../meeting-sdk/web/troubleshooting/error-codes.md](../../meeting-sdk/web/troubleshooting/error-codes.md)
