# Custom Video

Build fully branded video experiences with complete UI control.

## Overview

Use the Zoom Video SDK to create custom video applications with your own UI, branding, and user experience, all powered by Zoom's infrastructure.

## Skills Needed

- **zoom-video-sdk** - Primary

## Meeting SDK vs Video SDK

| Aspect | Meeting SDK | Video SDK |
|--------|-------------|-----------|
| UI | Zoom's UI | Your custom UI |
| Branding | Zoom branding | Your branding |
| Experience | Zoom meetings | Video sessions |
| Features | Full Zoom features | Core video features |

## Platform Options

| Platform | Use Case | Guide |
|----------|----------|-------|
| Web | Browser-based custom video | [video-sdk/SKILL.md](../../video-sdk/SKILL.md) |
| Linux | Headless bots, raw media capture/injection | [video-sdk/linux/linux.md](../../video-sdk/linux/linux.md) |
| iOS | Custom video on iPhone/iPad | - |
| Android | Custom video on Android | - |
| Desktop | Custom desktop video apps | - |

## Quick Start (Web)

```javascript
import ZoomVideo from '@zoom/videosdk';

// Join a session, then turn on the local camera and audio.
// `topic`, `signature`, `userName` and `password` come from your application.
const language = 'en-US';
const assetSource = 'CDN';

const client = ZoomVideo.createClient();
await client.init(language, assetSource);

const joinArgs = [topic, signature, userName, password];
await client.join(...joinArgs);

// Start video first, then audio.
const stream = client.getMediaStream();
await stream.startVideo();
await stream.startAudio();
```

## Common Tasks

### Building Custom Video Layouts

```javascript
// Initialize Video SDK
const client = ZoomVideo.createClient();
await client.init('en-US', 'CDN');
await client.join(topic, signature, userName, password);

const stream = client.getMediaStream();

// Start my video
await stream.startVideo();
await stream.renderVideo(
  document.querySelector('#my-video'),
  client.getSessionInfo().userId,
  1280, 720,  // width, height
  0, 0,       // x, y offset
  3           // quality (1-4)
);

// Listen for other participants
client.on('user-added', (payload) => {
  payload.forEach(async (user) => {
    if (user.bVideoOn) {
      await renderParticipantVideo(user.userId);
    }
  });
});

// Create a container for `userId` and render their video into it
async function renderParticipantVideo(userId) {
  const target = createVideoContainer(userId);
  const [width, height] = [640, 360];
  const [x, y] = [0, 0];
  const quality = 2;

  await stream.renderVideo(target, userId, width, height, x, y, quality);
}
```

### Gallery View Implementation

```javascript
// Lays out participants in a near-square grid, one page at a time.
// NOTE(review): getCanvas(userId) is not defined here; the app must provide it.
class GalleryView {
  // containerEl: element whose client size is divided into grid cells
  // maxPerPage: maximum number of participants rendered per page
  constructor(containerEl, maxPerPage = 25) {
    this.container = containerEl;
    this.maxPerPage = maxPerPage;
    this.currentPage = 0;
    this.participants = [];
  }
  
  // Render the participants that belong to the current page
  updateLayout() {
    // Removing participants can leave currentPage past the last page
    const pageCount = Math.ceil(this.participants.length / this.maxPerPage);
    this.currentPage = Math.max(0, Math.min(this.currentPage, pageCount - 1));
    
    const start = this.currentPage * this.maxPerPage;
    const visible = this.participants.slice(start, start + this.maxPerPage);
    
    // Nothing to draw; also avoids dividing by zero columns/rows below
    if (visible.length === 0) return;
    
    const cols = Math.ceil(Math.sqrt(visible.length));
    const rows = Math.ceil(visible.length / cols);
    
    const cellWidth = this.container.clientWidth / cols;
    const cellHeight = this.container.clientHeight / rows;
    
    // Render each participant in grid
    visible.forEach((userId, index) => {
      const x = (index % cols) * cellWidth;
      const y = Math.floor(index / cols) * cellHeight;
      
      stream.renderVideo(
        this.getCanvas(userId),
        userId,
        cellWidth, cellHeight,
        x, y, 2
      );
    });
  }
  
  // Add a participant (ignored if already present) and refresh the grid
  addParticipant(userId) {
    if (this.participants.includes(userId)) return;
    
    this.participants.push(userId);
    this.updateLayout();
  }
  
  // Remove a participant and refresh the grid
  removeParticipant(userId) {
    this.participants = this.participants.filter(id => id !== userId);
    this.updateLayout();
  }
}
```

### Speaker View Implementation

```javascript
// Shows the active speaker large and everyone else as a row of thumbnails.
// NOTE(review): getStripCanvas(userId) is not defined here, and nothing in
// this class fills `participants`; the app must provide both.
class SpeakerView {
  // mainEl: render target for the active speaker
  // stripEl: element stored for the thumbnail strip
  constructor(mainEl, stripEl) {
    this.mainVideo = mainEl;
    this.stripContainer = stripEl;
    this.activeSpeaker = null;
    this.participants = [];
  }
  
  // Move `userId` into the main view; does nothing if already shown there
  setActiveSpeaker(userId) {
    if (this.activeSpeaker === userId) return;
    
    // All speakers share mainVideo, so stop the previous one before switching
    if (this.activeSpeaker !== null) {
      stream.stopRenderVideo(this.mainVideo, this.activeSpeaker);
    }
    
    this.activeSpeaker = userId;
    
    // Render active speaker large
    stream.renderVideo(
      this.mainVideo,
      userId,
      1280, 720, 0, 0, 4  // High quality
    );
    
    // Update thumbnail strip
    this.updateStrip();
  }
  
  // Render every participant except the active speaker as a thumbnail
  updateStrip() {
    const others = this.participants.filter(id => id !== this.activeSpeaker);
    const thumbWidth = 160;
    const thumbHeight = 90;
    
    others.forEach((userId, index) => {
      stream.renderVideo(
        this.getStripCanvas(userId),
        userId,
        thumbWidth, thumbHeight,
        index * thumbWidth, 0, 1  // Lower quality
      );
    });
  }
}

// Auto-switch to active speaker
client.on('active-speaker', (payload) => {
  if (payload.userId) {
    speakerView.setActiveSpeaker(payload.userId);
  }
});
```

### Custom Controls

```javascript
// Audio controls: flip the mute state, then show the new state on the button
async function toggleMute() {
  const media = client.getMediaStream();
  const wasMuted = media.isAudioMuted();
  
  await (wasMuted ? media.unmuteAudio() : media.muteAudio());
  
  const nowMuted = !wasMuted;
  updateMuteButton(nowMuted);
}

// Video controls: stop the camera if it is capturing, otherwise start it and
// render the self view; the button is updated with the new state
async function toggleVideo() {
  const media = client.getMediaStream();
  
  if (media.isCapturingVideo()) {
    await media.stopVideo();
    updateVideoButton(false);
    return;
  }
  
  await media.startVideo();
  await media.renderVideo(myCanvas, myUserId, 1280, 720, 0, 0, 3);
  updateVideoButton(true);
}

// Device selection: switch to the camera identified by `deviceId`
async function switchCamera(deviceId) {
  await client.getMediaStream().switchCamera(deviceId);
}

// Switch to the microphone identified by `deviceId`
async function switchMicrophone(deviceId) {
  await client.getMediaStream().switchMicrophone(deviceId);
}

// Get available devices
const cameras = await ZoomVideo.getCameras();
const mics = await ZoomVideo.getMicrophones();
const speakers = await ZoomVideo.getSpeakers();
```

## Resources

- **Video SDK docs**: https://developers.zoom.us/docs/video-sdk/
- **Web sample**: https://github.com/zoom/videosdk-web-sample
- **UI Toolkit**: https://developers.zoom.us/docs/video-sdk/web/ui-toolkit/
