# Customer Support Co-Browsing

Enable real-time collaborative browsing between support agents and customers for efficient issue resolution and form completion assistance.

## Use Case Overview

**Problem**: Customers struggle to describe issues or complete complex forms, leading to long support calls and high frustration.

**Solution**: Use the Zoom Cobrowse SDK so support agents can view a customer's browser and guide them in real time, with privacy controls for sensitive data.

**Related Skills**: 
- [Zoom Cobrowse SDK](../../cobrowse-sdk/SKILL.md)
- [Contact Center Integration](contact-center-integration.md)

## Architecture

```
┌──────────────────────┐         ┌──────────────────────┐
│  Customer Browser    │         │  Support Agent       │
│  • View form/page    │◄───────►│  • View customer     │
│  • Share PIN         │  Sync   │  • Provide guidance  │
│  • Get assistance    │         │  • Draw annotations  │
└──────────────────────┘         └──────────────────────┘
           │                                │
           └────────────┬───────────────────┘
                        ▼
              ┌──────────────────────┐
              │  Your Auth Server    │
              │  • Generate JWTs     │
              │  • Log sessions      │
              │  • Track agents      │
              └──────────────────────┘
```

## Implementation Steps

### 1. Set Up Authentication Server

```javascript
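// server.js - JWT token generation
const express = require('express');
const { KJUR } = require('jsrsasign');

const app = express();
app.use(express.json()); // Parse JSON bodies so req.body is populated

app.post('/cobrowse-token', (req, res) => {
  // Simplified: role comes from the client here. In production, check it
  // against your own login session so a customer cannot request role 2.
  const { role, userId, userName, caseId } = req.body;
  
  const iat = Math.floor(Date.now() / 1000);
  const exp = iat + 60 * 60 * 2; // 2 hours
  
  const payload = {
    app_key: process.env.ZOOM_SDK_KEY,
    role_type: role,  // 1 = customer, 2 = agent
    user_id: userId,
    user_name: userName,
    iat,
    exp
  };
  
  // Sign on the server so the SDK secret never reaches the browser
  const token = KJUR.jws.JWS.sign('HS256', 
    JSON.stringify({ alg: 'HS256', typ: 'JWT' }), 
    JSON.stringify(payload), 
    process.env.ZOOM_SDK_SECRET
  );
  
  // Log session for tracking (defined under Session Management)
  logCobrowseSession(caseId, userId, role);
  
  res.json({ token });
});

app.listen(process.env.PORT || 3000); // Port 3000 is an example default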
```
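
When a token is rejected, it helps to check locally what the endpoint issued. A minimal sketch using Node's built-in `crypto` module instead of `jsrsasign`; `inspectToken` is a hypothetical helper, and it assumes the SDK secret was used as UTF-8 text when signing:

```javascript
const { createHmac, timingSafeEqual } = require('node:crypto');

// Hypothetical helper: verify an HS256 token and return its claims.
// Assumption: the secret is treated as UTF-8 text.
function inspectToken(token, secret, nowSeconds = Math.floor(Date.now() / 1000)) {
  const parts = token.split('.');
  if (parts.length !== 3) throw new Error('Malformed token');
  const [header, payload, signature] = parts;

  // Recompute the signature over "header.payload" and compare in constant time
  const expected = createHmac('sha256', secret).update(`${header}.${payload}`).digest();
  const actual = Buffer.from(signature, 'base64url');
  if (actual.length !== expected.length || !timingSafeEqual(actual, expected)) {
    throw new Error('Invalid signature');
  }

  // Check the expiry and the role claim (1 = customer, 2 = agent)
  const claims = JSON.parse(Buffer.from(payload, 'base64url').toString('utf8'));
  if (claims.exp <= nowSeconds) throw new Error('Token expired');
  if (![1, 2].includes(claims.role_type)) throw new Error('Unknown role_type');
  return claims;
}
```

Run this on the server only, since it needs the SDK secret.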

### 2. Integrate Customer Support Page

```html
<!-- support.html -->
<!DOCTYPE html>
<html>
<head>
  <script type="module">
    const ZOOM_SDK_KEY = 'YOUR_SDK_KEY';
    
    // Load Cobrowse SDK
    (function(r, a, b, f, c, d) {
      r[f] = r[f] || { init: function() { r.ZoomCobrowseSDKInitArgs = arguments }};
      var fragment = a.createDocumentFragment();
      function loadJs(url) {
        c = a.createElement(b);
        d = a.getElementsByTagName(b)[0];
        c["async"] = false;
        c.src = url;
        fragment.appendChild(c);
      }
      loadJs(`https://us01-zcb.zoom.us/static/resource/sdk/${ZOOM_SDK_KEY}/js/2.13.2`);
      d.parentNode.insertBefore(fragment, d);
    })(window, document, "script", "ZoomCobrowseSDK");
  </script>
</head>
<body>
  <div id="support-widget">
    <button id="start-cobrowse">Get Support Help</button>
    <div id="pin-display" style="display:none;">
      <p>Share this PIN with your support agent:</p>
      <div id="pin-code"></div>
    </div>
  </div>
  
  <!-- Customer form with sensitive fields -->
  <form id="customer-form">
    <input name="name" placeholder="Full Name">
    <input name="email" placeholder="Email">
    <input name="ssn" class="pii-mask" placeholder="SSN">
    <input name="account" class="pii-mask" placeholder="Account Number">
  </form>
  
  <script>
    let sessionRef = null;
    
    const settings = {
      allowAgentAnnotation: true,    // Agent can highlight fields
      allowCustomerAnnotation: false, // Customer can't annotate
      piiMask: {
        maskType: "custom_input",
        maskCssSelectors: ".pii-mask"  // Hide sensitive fields from agent
      }
    };
    
    // showNotification() and getCurrentCaseId() are helpers your app supplies
    ZoomCobrowseSDK.init(settings, function({ success, session, error }) {
      if (success) {
        sessionRef = session;
        
        session.on("pincode_updated", (payload) => {
          document.getElementById("pin-code").innerText = payload.pincode;
          document.getElementById("pin-display").style.display = "block";
        });
        
        session.on("agent_joined", () => {
          console.log("Support agent connected");
          showNotification("Agent is now viewing your screen");
        });
      } else {
        console.error("Cobrowse init failed", error);
      }
    });
    
    document.getElementById("start-cobrowse").addEventListener("click", async () => {
      // sessionRef stays null until init() succeeds
      if (!sessionRef) {
        showNotification("Support is still loading. Please try again.");
        return;
      }
      
      const caseId = getCurrentCaseId();
      
      const response = await fetch("/cobrowse-token", {
        method: "POST",
        headers: { "Content-Type": "application/json" },
        body: JSON.stringify({
          role: 1,
          userId: "customer_" + Date.now(),
          userName: "Customer",
          caseId: caseId
        })
      });
      
      const { token } = await response.json();
      sessionRef.start({ sdkToken: token });
    });
  </script>
</body>
</html>
```

### 3. Agent Portal Integration

```html
<!-- agent-portal.html -->
<!DOCTYPE html>
<html>
<head>
  <title>Support Agent - Co-Browse</title>
</head>
<body>
  <div class="agent-dashboard">
    <div class="case-info">
      <h2>Case #<span id="case-id"></span></h2>
      <p>Customer: <span id="customer-name"></span></p>
    </div>
    
    <iframe 
      id="cobrowse-frame"
      width="1024" 
      height="768"
      allow="autoplay *; camera *; microphone *; display-capture *; geolocation *;"
    ></iframe>
  </div>
  
  <script>
    async function loadCobrowseSession(caseId) {
      const response = await fetch("/cobrowse-token", {
        method: "POST",
        headers: { "Content-Type": "application/json" },
        body: JSON.stringify({
          role: 2,
          userId: "agent_" + Date.now(),
          userName: getAgentName(),
          caseId: caseId
        })
      });
      
      const { token } = await response.json();
      
      const iframe = document.getElementById("cobrowse-frame");
      iframe.src = `https://us01-zcb.zoom.us/sdkapi/zcb/frame-templates/desk?access_token=${token}`;
    }
    
    // Load cobrowse for the current case
    // (getCurrentCaseId() and getAgentName() are helpers your app supplies)
    const caseId = getCurrentCaseId();
    loadCobrowseSession(caseId);
  </script>
</body>
</html>
```
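
Both pages read `token` from `/cobrowse-token` without checking whether the request succeeded. One way to share that call and fail early is sketched here; `requestCobrowseToken` and its `fetchImpl` parameter are hypothetical names:

```javascript
// Hypothetical shared helper for the customer page and the agent portal.
// fetchImpl defaults to the global fetch and can be swapped out in tests.
async function requestCobrowseToken(params, fetchImpl = fetch) {
  const response = await fetchImpl('/cobrowse-token', {
    method: 'POST',
    headers: { 'Content-Type': 'application/json' },
    body: JSON.stringify(params) // { role, userId, userName, caseId }
  });

  // fetch resolves on HTTP errors, so the status must be checked explicitly
  if (!response.ok) {
    throw new Error(`Token request failed: HTTP ${response.status}`);
  }

  const { token } = await response.json();
  if (!token) throw new Error('Token missing from response');
  return token;
}
```

Catching the error lets the page show a message instead of starting a session or loading the iframe with an `undefined` token.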

## Key Features

### Privacy Masking

Hide sensitive customer data from the agent by listing the selectors and attributes to mask:

```javascript
const settings = {
  piiMask: {
    maskType: "custom_input",
    maskCssSelectors: ".pii-mask, .sensitive, [data-private]",
    maskHTMLAttributes: "data-private=true"
  }
};
```

**What gets masked** (once the field matches a configured selector):
- Social Security Numbers
- Credit Card Numbers
- Bank Account Numbers
- Passwords
- Any field with `.pii-mask` class
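
A sensitive field that is missing its class or attribute can stay visible to the agent, so a quick audit before launch is useful. A rough sketch, assuming sensitive fields can be recognized by name; `findUnmaskedFields`, the name pattern, and the field descriptor shape are all hypothetical:

```javascript
// Assumption: these name fragments identify sensitive fields in your forms
const SENSITIVE_NAME = /ssn|card|account|password/i;
// Classes taken from maskCssSelectors in the settings above
const MASK_CLASSES = ['pii-mask', 'sensitive'];

// Hypothetical audit: list sensitive-looking fields that match no mask selector
function findUnmaskedFields(fields) {
  return fields
    .filter((field) => SENSITIVE_NAME.test(field.name))
    .filter((field) => !field.dataPrivate &&
      !field.classes.some((cls) => MASK_CLASSES.includes(cls)))
    .map((field) => field.name);
}

console.log(findUnmaskedFields([
  { name: 'email', classes: [], dataPrivate: false },
  { name: 'ssn', classes: ['pii-mask'], dataPrivate: false },
  { name: 'account', classes: [], dataPrivate: false }
])); // [ 'account' ]
```

In the browser, the descriptors can be built with `[...form.elements].map((el) => ({ name: el.name, classes: [...el.classList], dataPrivate: el.hasAttribute('data-private') }))`. Name matching is a heuristic, so still confirm masking from the agent view.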

### Annotation Tools

Agents can guide customers visually:
- **Pen tool**: Highlight form fields
- **Rectangle**: Outline important sections
- **Pointer**: Direct attention to specific elements

### Session Management

Track and log all cobrowse sessions:

```javascript
function logCobrowseSession(caseId, userId, role) {
  const log = {
    caseId,
    userId,
    role: role === 1 ? 'customer' : 'agent',
    timestamp: new Date(),
    sessionType: 'cobrowse'
  };
  
  database.sessions.insert(log); // `database` stands in for your app's data layer
}
```

## Use Case Scenarios

### Scenario 1: Complex Form Assistance

**Context**: Customer struggles with multi-step insurance application

**Flow**:
1. Customer clicks "Get Help" on form page
2. PIN generated and displayed
3. Customer calls support, shares PIN
4. Agent enters PIN, sees customer's form
5. Agent uses annotation to highlight next field
6. Customer fills form with real-time guidance
7. Sensitive fields (SSN, medical info) masked from agent

**Outcome**: Form completed in 5 minutes instead of a 20-minute phone call

### Scenario 2: Technical Troubleshooting

**Context**: Customer can't find account settings

**Flow**:
1. Customer initiates cobrowse from help chat
2. Agent joins session
3. Agent uses pointer to show navigation path
4. Customer follows visual guidance
5. Issue resolved in real time

**Outcome**: No screen sharing software needed, instant resolution

### Scenario 3: Onboarding New Users

**Context**: First-time user needs guided tour

**Flow**:
1. Onboarding specialist starts cobrowse
2. Customer joins via PIN
3. Specialist guides through features
4. Annotations highlight key functions
5. Customer follows along in their browser

**Outcome**: Interactive onboarding, higher completion rate

## Security Considerations

### 1. Privacy Compliance

```javascript
// GDPR/CCPA compliant data handling
const privacySettings = {
  piiMask: {
    maskType: "custom_input",
    maskCssSelectors: ".pii-mask"
  },
  sessionRecording: false,  // Don't record sessions
  dataRetention: "24h"      // Auto-delete session logs
};
```
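
Session logs stored in your own database need a cleanup job to honor the 24-hour retention window. A minimal sketch, assuming each record has the `timestamp` written by `logCobrowseSession`; `splitByRetention` is a hypothetical helper:

```javascript
const RETENTION_MS = 24 * 60 * 60 * 1000; // Matches dataRetention: "24h"

// Hypothetical helper: separate logs to keep from logs past the retention window.
// Assumption: log.timestamp is a Date.
function splitByRetention(logs, now = new Date()) {
  const cutoff = now.getTime() - RETENTION_MS;
  const keep = [];
  const purge = [];
  for (const log of logs) {
    (log.timestamp.getTime() < cutoff ? purge : keep).push(log);
  }
  return { keep, purge };
}
```

A scheduled job could delete the `purge` records. If audit rules require longer retention, adjust the window to match.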

### 2. Agent Authentication

```javascript
// Verify agent credentials before token generation
async function validateAgent(agentId) {
  const agent = await database.agents.findOne({ id: agentId });
  
  if (!agent || !agent.cobrowseEnabled) {
    throw new Error("Agent not authorized for cobrowse");
  }
  
  return agent;
}
```
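
This check only protects sessions if the agent ID comes from your login system rather than the request body. One possible way to gate the agent role, assuming a server-side login session that carries an `agentId`; `resolveRole`, `loginSession`, and the in-memory `agents` map are hypothetical:

```javascript
const ROLE_CUSTOMER = 1;
const ROLE_AGENT = 2;

// Hypothetical in-memory stand-in for the agents table
const agents = new Map([
  ['agent_42', { id: 'agent_42', cobrowseEnabled: true }],
  ['agent_77', { id: 'agent_77', cobrowseEnabled: false }]
]);

// Return the role to sign into the JWT, or throw if the caller may not have it.
// Assumption: loginSession is set by your auth middleware, never by the client.
function resolveRole(requestedRole, loginSession) {
  if (requestedRole === ROLE_CUSTOMER) return ROLE_CUSTOMER;
  if (requestedRole !== ROLE_AGENT) throw new Error('Unknown role');

  const agent = agents.get(loginSession?.agentId);
  if (!agent || !agent.cobrowseEnabled) {
    throw new Error('Agent not authorized for cobrowse');
  }
  return ROLE_AGENT;
}
```

The token endpoint would call this before building the payload and return HTTP 403 when it throws.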

### 3. Session Limits

- Max 5 agents per customer session
- 2-hour token expiration
- Automatic session end on inactivity (10 minutes)
- HTTPS required for all connections
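
If your app tracks these limits itself (for example, to warn before a timeout), the agent cap and idle window could be modeled as follows. This is a sketch of app-side bookkeeping, not an SDK feature; `SessionLimits` and its methods are hypothetical:

```javascript
const MAX_AGENTS = 5;                 // Max agents per customer session
const IDLE_LIMIT_MS = 10 * 60 * 1000; // 10 minutes of inactivity

// Hypothetical per-session tracker; times are milliseconds, e.g. Date.now()
class SessionLimits {
  constructor(now) {
    this.agents = new Set();
    this.lastActivity = now;
  }

  // Reject a new agent once the cap is reached; an agent already present may rejoin
  addAgent(agentId, now) {
    if (!this.agents.has(agentId) && this.agents.size >= MAX_AGENTS) {
      throw new Error('Agent limit reached');
    }
    this.agents.add(agentId);
    this.touch(now);
  }

  removeAgent(agentId) {
    this.agents.delete(agentId);
  }

  // Record activity to reset the idle window
  touch(now) {
    this.lastActivity = now;
  }

  isIdle(now) {
    return now - this.lastActivity >= IDLE_LIMIT_MS;
  }
}
```

Passing `now` in explicitly keeps the limits easy to test without real timers.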

## Metrics and Analytics

Track cobrowse effectiveness:

```javascript
// Track session metrics (example values; calculateDuration, startTime,
// endTime, and analytics are supplied by your app)
const metrics = {
  sessionDuration: calculateDuration(startTime, endTime),
  issueResolved: true,
  customerSatisfaction: 5,
  formFieldsCompleted: 12,
  annotationsUsed: 8
};

analytics.track('cobrowse_session_completed', metrics);
```

**Key Metrics**:
- Average session duration
- Issue resolution rate
- Customer satisfaction (CSAT)
- Time saved vs phone support
- Conversion rate (form completion)
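
These metrics can be rolled up from the per-session records. A minimal sketch, assuming `sessionDuration` is in minutes; `summarizeSessions`, the `formCompleted` flag, and `phoneBaselineMinutes` are hypothetical additions:

```javascript
// Hypothetical roll-up of per-session metrics.
// Assumptions: sessionDuration is in minutes; formCompleted is a boolean your app records.
function summarizeSessions(sessions, phoneBaselineMinutes) {
  if (sessions.length === 0) return null; // Avoid dividing by zero

  const average = (pick) =>
    sessions.reduce((sum, s) => sum + pick(s), 0) / sessions.length;

  const avgDuration = average((s) => s.sessionDuration);
  return {
    avgDuration,
    resolutionRate: average((s) => (s.issueResolved ? 1 : 0)),
    avgCsat: average((s) => s.customerSatisfaction),
    minutesSavedPerSession: phoneBaselineMinutes - avgDuration,
    conversionRate: average((s) => (s.formCompleted ? 1 : 0))
  };
}
```

The phone baseline should come from your own call data for comparable issues.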

## Integration with Existing Systems

### Salesforce Integration

```javascript
// Log cobrowse session to Salesforce case
// (`salesforce` stands in for your API client; the __c custom fields must exist in your org)
async function logToSalesforce(caseId, sessionData) {
  await salesforce.cases.update(caseId, {
    Cobrowse_Session_Date__c: new Date(),
    Cobrowse_PIN__c: sessionData.pin,
    Agent_Id__c: sessionData.agentId,
    Session_Duration__c: sessionData.duration
  });
}
```

### Zendesk Integration

```javascript
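// Add a private cobrowse note to a Zendesk ticket
// (`zendesk` stands in for your API client)
async function logToZendesk(ticketId, { pin, duration }) {
  await zendesk.tickets.addComment(ticketId, {
    body: `Cobrowse session completed. PIN: ${pin}. Duration: ${duration}`,
    public: false
  });
}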
```

## Best Practices

1. **Clear Privacy Disclosure**
   - Inform customer what agent can see
   - Display "Agent is viewing your screen" banner

2. **Selective Masking**
   - Mask by default, unmask if needed
   - Use `.pii-mask` class liberally

3. **Session Logging**
   - Track all sessions for compliance
   - Log agent actions for quality assurance

4. **Agent Training**
   - Train agents on privacy controls
   - Establish annotation best practices

5. **Customer Consent**
   - Get explicit consent before starting
   - Allow customer to end session anytime
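
Disclosure, consent, and logging can be combined into one gate in front of `session.start()`. A rough sketch; `startWithConsent`, `askConsent`, `auditLog`, and the disclosure wording are hypothetical:

```javascript
// Example wording only; have it reviewed for your jurisdiction
const DISCLOSURE =
  'A support agent will see this page. Masked fields stay hidden. Continue?';

// Hypothetical gate: ask first, record the answer, and start only on an explicit yes
function startWithConsent(session, sdkToken, askConsent, auditLog) {
  const granted = askConsent(DISCLOSURE) === true;
  auditLog.push({ event: 'cobrowse_consent', granted, timestamp: new Date() });

  if (granted) {
    session.start({ sdkToken });
  }
  return granted;
}
```

In the browser, `askConsent` could be `(message) => window.confirm(message)`. Refusals are logged too, so the audit trail covers both outcomes.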

## Cost Considerations

**Zoom SDK Pricing**:
- Pay per cobrowse minute
- SDK Universal Credits required
- See [Zoom pricing](https://zoom.us/pricing/sdk)

**Estimated Costs**:
- 100 sessions/day × 10 min avg = 1,000 minutes/day
- ~$30-50/day depending on plan
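
Dividing $30-50 by 1,000 minutes implies roughly $0.03-0.05 per minute. The sketch below reuses that arithmetic for other volumes; the rates are inferred from the estimate above, not quoted prices, and `estimateDailyCost` is a hypothetical helper:

```javascript
// Hypothetical estimator.
function estimateDailyCost(sessionsPerDay, avgMinutes, ratePerMinute) {
  const minutes = sessionsPerDay * avgMinutes;
  const cost = Math.round(minutes * ratePerMinute * 100) / 100; // Round to cents
  return { minutes, cost };
}

console.log(estimateDailyCost(100, 10, 0.03)); // { minutes: 1000, cost: 30 }
console.log(estimateDailyCost(100, 10, 0.05)); // { minutes: 1000, cost: 50 }
```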

## Related Resources

- [Zoom Cobrowse SDK Documentation](../../cobrowse-sdk/SKILL.md)
- [Get Started Guide](../../cobrowse-sdk/get-started.md)
- [Session Events Reference](../../cobrowse-sdk/references/session-events.md)
- [Privacy Masking Example](../../cobrowse-sdk/examples/privacy-masking.md)
- [Contact Center Integration](contact-center-integration.md)

## Common Issues

**Issue**: Customer can't see PIN  
**Solution**: Check that the `pincode_updated` event handler is attached

**Issue**: Agent sees sensitive data  
**Solution**: Verify that the `.pii-mask` class is applied to every sensitive field

**Issue**: Session disconnects on page refresh  
**Solution**: Implement the auto-reconnection pattern (see [Auto-Reconnection](../../cobrowse-sdk/examples/auto-reconnection.md))

## Next Steps

1. Review [Get Started Guide](../../cobrowse-sdk/get-started.md)
2. Set up auth server using [JWT Authentication](../../cobrowse-sdk/concepts/jwt-authentication.md)
3. Integrate customer page with [Customer Integration](../../cobrowse-sdk/examples/customer-integration.md)
4. Deploy agent portal with [Agent Integration](../../cobrowse-sdk/examples/agent-integration.md)
5. Test privacy masking with [Privacy Masking Example](../../cobrowse-sdk/examples/privacy-masking.md)
