# Electron Meeting Embed

Use this flow when you need Zoom meetings embedded inside a desktop Electron application.

## When to Use

- You ship a desktop app built with Electron.
- You need native-like meeting controls inside your app's own workflows.
- You need meeting modules beyond basic join/leave (recording, participants, sharing, raw data).

## Skill Chain

1. [meeting-sdk/electron](../../meeting-sdk/electron/SKILL.md)
2. [zoom-oauth](../../oauth/SKILL.md)

## Typical Flow

1. The backend signs a short-lived Meeting SDK JWT.
2. The Electron app initializes the SDK and authenticates with that JWT.
3. The app joins or starts a meeting and binds the meeting controllers.
4. The app enables optional advanced modules (raw data, webinar, whiteboard) as needed.
5. The app leaves the meeting and explicitly cleans up the SDK.
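
The steps above can be sketched as follows. This is a minimal sketch, assuming an HS256 token with `appKey`, `iat`, `exp`, and `tokenExp` claims and a 30-minute lifetime (check these against the current Meeting SDK docs). The `sdk` object and its methods (`init`, `authenticate`, `join`, `bindControllers`, `enableModule`, `waitForExitRequest`, `leave`, `cleanup`) are a hypothetical promise-based adapter you would write around the real SDK, not Zoom's API. `signMeetingSdkJwt`, `runMeetingSession`, and `fetchJwt` are also hypothetical names.

```javascript
const { createHmac } = require("node:crypto");

// Step 1, backend only (hypothetical helper): the secret should never ship in the Electron bundle.
// Assumption: HS256, the claim names below, and a 1800 s default lifetime.
function signMeetingSdkJwt(clientId, clientSecret, ttlSeconds = 1800, nowMs = Date.now()) {
  const encode = (value) => Buffer.from(JSON.stringify(value)).toString("base64url");
  const iat = Math.floor(nowMs / 1000); // JWT timestamps are in seconds
  const exp = iat + ttlSeconds;
  const header = { alg: "HS256", typ: "JWT" };
  const payload = { appKey: clientId, iat, exp, tokenExp: exp };
  const signingInput = `${encode(header)}.${encode(payload)}`;
  const signature = createHmac("sha256", clientSecret).update(signingInput).digest("base64url");
  return `${signingInput}.${signature}`;
}

// Steps 2-5, Electron side (hypothetical helper).
// Assumption: `sdk` is your own promise-based adapter; these are NOT Zoom method names.
// `fetchJwt` is a hypothetical function that requests the token from your backend.
async function runMeetingSession(sdk, fetchJwt, meeting, optionalModules = []) {
  const jwt = await fetchJwt();
  await sdk.init();
  let joined = false;
  try {
    await sdk.authenticate(jwt);
    await sdk.join(meeting);
    joined = true;
    await sdk.bindControllers();
    for (const name of optionalModules) {
      await sdk.enableModule(name); // enable only what this session needs
    }
    await sdk.waitForExitRequest(); // resolves when the user asks to leave
  } finally {
    try {
      if (joined) await sdk.leave(); // skip leave if the join never succeeded
    } finally {
      await sdk.cleanup(); // runs even when an earlier step or leave() throws
    }
  }
}
```

The two functions share a block only for brevity; in practice the signer lives on the server and the session runner lives in the app. The nested `finally` keeps step 5 reliable: once `init` has succeeded, a failed authentication, join, or leave still ends in cleanup.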

## References

- [Electron Meeting SDK Skill](../../meeting-sdk/electron/SKILL.md)
- [Lifecycle Workflow](../../meeting-sdk/electron/concepts/lifecycle-workflow.md)
- [Deprecated and Contradictions](../../meeting-sdk/electron/troubleshooting/deprecated-and-contradictions.md)
