# Embed Meetings

Embed the full Zoom meeting experience into your web, mobile, or desktop application.

## Overview

Use the Zoom Meeting SDK to run complete Zoom meetings inside your application, using Zoom's own UI and features.

## Skills Needed

- **zoom-meeting-sdk** - Primary

## Platform Options

| Platform | Integration Options |
|----------|---------------------|
| Web | Component View, Client View |
| iOS | Native SDK |
| Android | Native SDK |
| Desktop | Native SDK |

## Web Views

| View | Description |
|------|-------------|
| Component View | Extractable, customizable UI elements |
| Client View | Full-page Zoom meeting experience |

## Quick Start (Web Component View)

```javascript
import ZoomMtgEmbedded from '@zoom/meetingsdk/embedded';

const client = ZoomMtgEmbedded.createClient();

// Wait for initialization to finish before joining
await client.init({
  zoomAppRoot: document.getElementById('meetingSDKElement'),
  language: 'en-US',
});

await client.join({
  sdkKey: 'YOUR_SDK_KEY',
  signature: 'YOUR_SIGNATURE',
  meetingNumber: 'MEETING_NUMBER',
  userName: 'User Name',
});
```
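The `signature` value is a JWT signed with your SDK secret, so generate it on your server and never in the browser. The following is a minimal Node.js sketch, assuming HS256 signing, the claim names shown, and role `0` for participants and `1` for hosts; confirm these against the Meeting SDK docs for your version. `createMeetingSignature` and its parameters are hypothetical names.

```javascript
const { createHmac } = require('node:crypto');

// Hypothetical helper: builds an HS256-signed JWT for joining one meeting.
// Assumption: these claim names and role values match your SDK version.
function createMeetingSignature({
  sdkKey,
  sdkSecret,
  meetingNumber,
  role, // Assumed: 0 = participant, 1 = host
  nowSeconds = Math.floor(Date.now() / 1000),
}) {
  const iat = nowSeconds - 30; // Backdate slightly to tolerate clock skew
  const exp = iat + 2 * 60 * 60; // Assumed two-hour lifetime

  const header = { alg: 'HS256', typ: 'JWT' };
  const payload = { appKey: sdkKey, sdkKey, mn: meetingNumber, role, iat, exp, tokenExp: exp };

  // A JWT is base64url(header).base64url(payload).base64url(HMAC of the first two parts)
  const encode = (value) => Buffer.from(JSON.stringify(value)).toString('base64url');
  const unsigned = `${encode(header)}.${encode(payload)}`;
  const mac = createHmac('sha256', sdkSecret).update(unsigned).digest('base64url');
  return `${unsigned}.${mac}`;
}
```

Return the result from an authenticated endpoint and pass it as `signature` to `join()`, so the secret stays on the server.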

## Common Tasks

### Component View Setup

Component View embeds the meeting in a specific DOM element, allowing you to build UI around it.

```javascript
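import ZoomMtgEmbedded from '@zoom/meetingsdk/embedded';

// Placeholders: replace with your SDK key and a server-generated signature
const SDK_KEY = 'YOUR_SDK_KEY';
const signature = 'YOUR_SIGNATURE';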

// Create client
const client = ZoomMtgEmbedded.createClient();

// Initialize
await client.init({
  zoomAppRoot: document.getElementById('meetingSDKElement'),
  language: 'en-US',
  customize: {
    video: {
      isResizable: true,
      viewSizes: {
        default: { width: 1000, height: 600 },
        ribbon: { width: 300, height: 700 }
      }
    },
    meetingInfo: ['topic', 'host', 'mn', 'pwd', 'telPwd', 'invite', 'participant', 'dc', 'enctype'],
    toolbar: {
      buttons: [
        { text: 'Custom', className: 'CustomButton', onClick: () => console.log('Custom clicked') }
      ]
    }
  }
});

// Join meeting
await client.join({
  sdkKey: SDK_KEY,
  signature: signature,
  meetingNumber: '123456789',
  password: 'password',
  userName: 'John Doe',
  userEmail: 'john@example.com'
});
```
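`document.getElementById` returns `null` when the container is missing, and a join attempt can fail (for example, on a wrong password). A minimal sketch that guards both cases, assuming `init()` and `join()` reject on failure; `startComponentMeeting` is a hypothetical helper, not part of the SDK.

```javascript
// Hypothetical helper: initializes the Component View client, then joins.
// Assumption: client.init() and client.join() return promises that reject on failure.
async function startComponentMeeting(client, rootElement, joinOptions) {
  if (!rootElement) {
    throw new Error('Meeting container element not found');
  }

  // Initialization failures propagate to the caller
  await client.init({ zoomAppRoot: rootElement, language: 'en-US' });

  try {
    await client.join(joinOptions);
    return { joined: true };
  } catch (error) {
    // Join failures are returned so the surrounding UI can show a retry prompt
    return { joined: false, error };
  }
}
```

Call it as `startComponentMeeting(client, document.getElementById('meetingSDKElement'), joinOptions)` after the container has rendered.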

### Client View Setup

Client View opens a full-page meeting experience (traditional Zoom UI).

```javascript
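import { ZoomMtg } from '@zoom/meetingsdk';

// Placeholders: replace with your SDK key and a server-generated signature
const SDK_KEY = 'YOUR_SDK_KEY';
const signature = 'YOUR_SIGNATURE';

// Preload the WebAssembly files and prepare the SDK's resources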
ZoomMtg.preLoadWasm();
ZoomMtg.prepareWebSDK();

// Initialize
ZoomMtg.init({
  leaveUrl: 'https://your-app.com/meeting-ended',
  success: () => {
    ZoomMtg.join({
      sdkKey: SDK_KEY,
      signature: signature,
      meetingNumber: '123456789',
      passWord: 'password', // Client View uses `passWord`; Component View uses `password`
      userName: 'John Doe',
      userEmail: 'john@example.com',
      success: (res) => {
        console.log('Joined meeting', res);
      },
      error: (err) => {
        console.error('Join error', err);
      }
    });
  },
  error: (err) => {
    console.error('Init error', err);
  }
});
```
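Client View reports results through nested `success` and `error` callbacks. If the rest of your code uses `async`/`await`, you can wrap both steps in one promise. This is a minimal sketch, assuming `init()` and `join()` each accept `success` and `error` callbacks; `joinClientView` is a hypothetical helper.

```javascript
// Hypothetical helper: wraps the Client View init-then-join callbacks in a promise.
// Assumption: both init() and join() accept `success` and `error` callbacks.
function joinClientView(zoomMtg, leaveUrl, joinOptions) {
  return new Promise((resolve, reject) => {
    zoomMtg.init({
      leaveUrl,
      // Join only after initialization succeeds
      success: () => zoomMtg.join({ ...joinOptions, success: resolve, error: reject }),
      error: reject,
    });
  });
}
```

With this wrapper, `await joinClientView(ZoomMtg, leaveUrl, joinOptions)` inside a single `try`/`catch` handles failures from either step.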

### Customizing Meeting UI

```javascript
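// Component View: `client` comes from ZoomMtgEmbedded.createClient()
// Placeholder for your own button handler
const showInfo = () => console.log('Info clicked');

// Hide meeting info, add a toolbar button, and set the video layout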
await client.init({
  zoomAppRoot: document.getElementById('meetingSDKElement'),
  customize: {
    // Hide meeting info
    meetingInfo: [],
    
    // Customize toolbar
    toolbar: {
      buttons: [
        // Add custom buttons
        {
          text: 'Info',
          className: 'info-btn',
          onClick: () => showInfo()
        }
      ]
    },
    
    // Video layout
    video: {
      viewSizes: {
        default: { width: 1280, height: 720 }
      },
      popper: {
        disableDraggable: false
      }
    },
    
    // Active speaker view
    activeStateEnabledMode: {
      enabled: true
    }
  }
});

// Change view programmatically
client.changeView('gallery');  // 'speaker' | 'gallery' | 'ribbon'
```
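When several screens embed meetings with different layouts, building the `customize` object from a few inputs keeps the settings consistent. A minimal sketch that uses only the `meetingInfo`, `toolbar`, and `video` keys shown on this page; `buildCustomize`, its parameters, and the class-name scheme are hypothetical.

```javascript
// Hypothetical helper: builds the `customize` option for client.init().
// `actions` (assumed shape) maps a button label to its click handler.
function buildCustomize({ meetingInfo = [], actions = {}, width = 1280, height = 720 } = {}) {
  return {
    // An empty list hides the meeting info fields
    meetingInfo,
    toolbar: {
      buttons: Object.entries(actions).map(([text, onClick]) => ({
        text,
        // Hypothetical scheme: 'Info' becomes 'info-btn'
        className: `${text.toLowerCase().replace(/\s+/g, '-')}-btn`,
        onClick,
      })),
    },
    video: { viewSizes: { default: { width, height } } },
  };
}
```

For example, pass `customize: buildCustomize({ actions: { Info: showInfo } })` to `client.init()`.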

### Handling Meeting Events

```javascript
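// Component View: `client` comes from ZoomMtgEmbedded.createClient()
// Placeholder for your own cleanup logic
const handleMeetingEnd = () => console.log('Cleaning up meeting UI');

// Meeting status events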
client.on('connection-change', (payload) => {
  const { state } = payload;
  switch (state) {
    case 'Connected':
      console.log('Connected to meeting');
      break;
    case 'Reconnecting':
      console.log('Reconnecting...');
      break;
    case 'Closed':
      console.log('Meeting ended');
      handleMeetingEnd();
      break;
  }
});

// User events
client.on('user-added', (payload) => {
  console.log('User joined:', payload);
});

client.on('user-removed', (payload) => {
  console.log('User left:', payload);
});

// Audio/video events
client.on('active-speaker', (payload) => {
  console.log('Active speaker:', payload.userId);
});

// Error handling (also catch rejected promises from init() and join())
client.on('error', (payload) => {
  console.error('SDK Error:', payload);
});
```
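The user events can drive application state, such as a participant list rendered next to the meeting. A minimal sketch, assuming each user object carries a `userId` and that a payload may hold one user or an array of users; `trackParticipants` is a hypothetical helper.

```javascript
// Hypothetical helper: keeps a live map of participants keyed by userId.
// Assumption: user payloads are a single user object or an array, each with a `userId`.
function trackParticipants(client) {
  const participants = new Map();
  const toList = (payload) => (Array.isArray(payload) ? payload : [payload]);

  client.on('user-added', (payload) => {
    for (const user of toList(payload)) participants.set(user.userId, user);
  });

  client.on('user-removed', (payload) => {
    for (const user of toList(payload)) participants.delete(user.userId);
  });

  // Drop all entries once the meeting connection closes
  client.on('connection-change', ({ state }) => {
    if (state === 'Closed') participants.clear();
  });

  return participants;
}
```

Register the listeners before calling `join()` so early events are not missed.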

### Leave/End Meeting

```javascript
// Component View: call one of the following, not both

// Leave the meeting (any participant)
await client.leaveMeeting();

// End the meeting for everyone (host only)
await client.endMeeting();

// Client View: after leaving, the user is redirected to the leaveUrl passed to init()
```
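A single exit button has to choose between the two calls, because only the host can end the meeting. A minimal sketch, assuming your application already knows whether the current user is the host; `exitMeeting`, `isHost`, and `endForAll` are hypothetical names.

```javascript
// Hypothetical helper: ends the meeting only when a host explicitly asks to.
// Assumption: `isHost` comes from your own application state.
async function exitMeeting(client, { isHost = false, endForAll = false } = {}) {
  if (isHost && endForAll) {
    await client.endMeeting();
    return 'ended';
  }
  // Participants, and hosts who did not choose "end for all", just leave
  await client.leaveMeeting();
  return 'left';
}
```

Defaulting to `leaveMeeting()` avoids closing the meeting for everyone by accident.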

## Native SDK (iOS/Android)

For native mobile apps, see:
- [Meeting SDK iOS](../../meeting-sdk/references/ios.md)
- [Meeting SDK Android](../../meeting-sdk/references/android.md)

## Resources

- **Meeting SDK docs**: https://developers.zoom.us/docs/meeting-sdk/
- **Web sample**: https://github.com/zoom/meetingsdk-web-sample
- **Component View docs**: https://developers.zoom.us/docs/meeting-sdk/web/component-view/
