# Enterprise App Deployment (Account-Wide Install / Approval)

Questions that come up frequently in the forum clusters:

- "How do I deploy an app to an entire company?"
- "How do I allow other users to use my app?"
- "Why can only the admin use it?"

## Skills Needed

| Order | Skill | Purpose |
|------:|------|---------|
| 1 | **zoom-general** | Understand Marketplace deployment/approval concepts |
| 2 | **zoom-rest-api** (optional) | Automate admin tasks (where supported) |

## What To Clarify Upfront

- Is this an internal app (single account) or a public Marketplace app?
- Which deployment model does the customer want?
  - Admin pre-approval, followed by each user installing the app
  - Account-level installation
  - Installs restricted to specific users or groups
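
One way to keep these questions from being skipped is to record the answers and list whatever is still open. This is a minimal sketch: `DeploymentIntake`, `open_questions`, the field names, and the string values are all hypothetical and do not correspond to Zoom API fields or Marketplace settings.

```python
from dataclasses import dataclass, field
from typing import Optional


@dataclass
class DeploymentIntake:
    # Hypothetical record: these fields are assumptions, not Zoom API fields.
    # None means the customer has not answered yet.
    audience: Optional[str] = None        # "internal" or "public"
    install_flow: Optional[str] = None    # "preapproval" or "account_level"
    restrict_installs: Optional[bool] = None
    allowed_users_or_groups: list[str] = field(default_factory=list)


def open_questions(intake: DeploymentIntake) -> list[str]:
    """Return the questions that still need an answer (hypothetical helper)."""
    questions = []
    if intake.audience not in ("internal", "public"):
        questions.append("Internal app or public Marketplace app?")
    if intake.install_flow not in ("preapproval", "account_level"):
        questions.append("Admin pre-approval or account-level installation?")
    if intake.restrict_installs is None:
        questions.append("Should installs be restricted?")
    elif intake.restrict_installs and not intake.allowed_users_or_groups:
        # A restriction is only actionable once the allowed set is known.
        questions.append("Which users or groups may install the app?")
    return questions


print(open_questions(DeploymentIntake(audience="internal", restrict_installs=True)))
# ['Admin pre-approval or account-level installation?', 'Which users or groups may install the app?']
```

An empty list means the basics are covered and troubleshooting can start from a known target setup.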

## Common Fix Patterns

- Confirm the app is configured for the intended audience (internal or public) and the intended install flow.
- Confirm the required scopes are approved, and have users re-consent if the scopes changed.
- If users are blocked from installing or using the app, check the Marketplace policies set by the account admin.
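
These checks can be sketched as a small triage function. It assumes the granted scopes are available as a space-delimited string, following the OAuth 2.0 convention for the `scope` value. The function names, the boolean inputs, and the scope names (`scope:a`, `scope:b`) are hypothetical placeholders, and the sketch makes no Zoom API calls.

```python
def missing_scopes(required: set[str], granted_scope: str) -> list[str]:
    # Assumption: granted_scope is a space-delimited OAuth 2.0 scope string.
    # The comparison is an exact string match.
    return sorted(required - set(granted_scope.split()))


def triage(audience_and_flow_ok: bool, required: set[str],
           granted_scope: str, user_blocked: bool) -> list[str]:
    """Return suggested follow-ups, one per failed check (hypothetical helper)."""
    actions = []
    if not audience_and_flow_ok:
        actions.append("Fix the app audience or install flow")
    missing = missing_scopes(required, granted_scope)
    if missing:
        # A grant that lacks required scopes may predate a scope change.
        actions.append("Approve scopes and re-consent: " + ", ".join(missing))
    if user_blocked:
        actions.append("Review account admin Marketplace policies")
    return actions


# Placeholder scope names, not real Zoom scopes.
print(triage(True, {"scope:a", "scope:b"}, "scope:a", user_blocked=False))
# ['Approve scopes and re-consent: scope:b']
```

The function reports every failed check instead of stopping at the first, since more than one cause can apply to the same user.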

## Links

- `marketplace-publishing.md`
- `../references/marketplace.md`

