# Flutter Video Sessions

Use this flow to build custom real-time video sessions in a Flutter mobile app.

## When to Use

- You need full control over the UI/UX instead of using the Zoom Meeting UI.
- You are building the session experience for iOS and Android in Flutter.
- You need features exposed through SDK helpers, such as chat, sharing, recording, or transcription.

## Skill Chain

1. [video-sdk/flutter](../../video-sdk/flutter/SKILL.md)
2. [zoom-oauth](../../oauth/SKILL.md)

## Typical Flow

1. The backend signs a short-lived Video SDK JWT.
2. The Flutter app initializes the SDK and binds its event listeners.
3. The app joins the session, then activates media and helpers.
4. The app leaves the session and explicitly cleans up SDK resources.

## References

- [Flutter Video SDK Skill](../../video-sdk/flutter/SKILL.md)
- [Lifecycle Workflow](../../video-sdk/flutter/concepts/lifecycle-workflow.md)
- [Session Join Pattern](../../video-sdk/flutter/examples/session-join-pattern.md)
