# Form Completion Assistant with Co-Browsing

Guide customers through complex forms in real time using visual assistance and privacy-protected co-browsing.

## Use Case Overview

**Problem**: Customers abandon forms at high rates because the forms are complex or confusing, or because they are unsure what to enter.

**Solution**: Integrate the Zoom Cobrowse SDK so agents can give real-time visual guidance while privacy masking hides sensitive customer data.

**Related Skills**:
- [Zoom Cobrowse SDK](../../cobrowse-sdk/SKILL.md)
- [Customer Support Co-Browsing](customer-support-cobrowsing.md)

## Target Scenarios

### Financial Services
- Loan applications
- Account opening forms
- Investment questionnaires
- Insurance claims

### Healthcare
- Patient intake forms
- Insurance enrollment
- Medical history questionnaires
- Telehealth registration

### E-Commerce
- Complex checkout flows
- B2B order forms
- Subscription sign-ups
- Custom product configurators

## Implementation

### Quick Start Pattern

```html
<!DOCTYPE html>
<html>
<head>
  <title>Loan Application - Form Assistant</title>
  <script type="module">
    const ZOOM_SDK_KEY = 'YOUR_SDK_KEY';
    
    // Load Cobrowse SDK
    (function(r, a, b, f, c, d) {
      r[f] = r[f] || { init: function() { r.ZoomCobrowseSDKInitArgs = arguments }};
      var fragment = a.createDocumentFragment();
      function loadJs(url) {
        c = a.createElement(b);
        d = a.getElementsByTagName(b)[0];
        c["async"] = false;
        c.src = url;
        fragment.appendChild(c);
      }
      loadJs(`https://us01-zcb.zoom.us/static/resource/sdk/${ZOOM_SDK_KEY}/js/2.13.2`);
      d.parentNode.insertBefore(fragment, d);
    })(window, document, "script", "ZoomCobrowseSDK");
  </script>
</head>
<body>
  <div class="form-header">
    <h1>Loan Application</h1>
    <button id="help-btn">Need Help Completing This Form?</button>
  </div>
  
  <form id="loan-application">
    <!-- Step 1: Personal Information -->
    <section class="form-step" data-step="1">
      <h2>Personal Information</h2>
      <input name="firstName" placeholder="First Name" required>
      <input name="lastName" placeholder="Last Name" required>
      <input name="email" type="email" placeholder="Email" required>
      <input name="phone" type="tel" placeholder="Phone Number" required>
    </section>
    
    <!-- Step 2: Sensitive Information (MASKED) -->
    <section class="form-step" data-step="2">
      <h2>Identification</h2>
      <input name="ssn" class="pii-mask" placeholder="SSN" 
             pattern="[0-9]{3}-[0-9]{2}-[0-9]{4}">
      <small>🔒 This field is hidden from support agents</small>
      
      <input name="dob" class="pii-mask" type="date" placeholder="Date of Birth">
      <small>🔒 This field is hidden from support agents</small>
    </section>
    
    <!-- Step 3: Financial Information (PARTIALLY MASKED) -->
    <section class="form-step" data-step="3">
      <h2>Financial Information</h2>
      <input name="income" type="number" placeholder="Annual Income">
      <input name="employer" placeholder="Employer Name">
      
      <input name="accountNumber" class="pii-mask" placeholder="Bank Account Number">
      <small>🔒 This field is hidden from support agents</small>
      
      <input name="routingNumber" class="pii-mask" placeholder="Routing Number">
      <small>🔒 This field is hidden from support agents</small>
    </section>
    
    <!-- Step 4: Loan Details -->
    <section class="form-step" data-step="4">
      <h2>Loan Request</h2>
      <input name="loanAmount" type="number" placeholder="Requested Amount">
      <select name="loanPurpose">
        <option value="">Select Purpose</option>
        <option value="home">Home Purchase</option>
        <option value="auto">Auto Purchase</option>
        <option value="personal">Personal</option>
      </select>
    </section>
    
    <button type="submit">Submit Application</button>
  </form>
  
  <div id="help-widget" style="display:none;">
    <p>Share this PIN with your support agent:</p>
    <div id="pin-code"></div>
    <button id="end-session">End Assistance</button>
  </div>
  
  <script>
    let sessionRef = null;
    let currentStep = 1;
    
    const settings = {
      allowAgentAnnotation: true,     // Agent can highlight fields
      allowCustomerAnnotation: false,
      piiMask: {
        maskType: "custom_input",
        maskCssSelectors: ".pii-mask"  // Hide sensitive fields
      }
    };
    
    ZoomCobrowseSDK.init(settings, function({ success, session, error }) {
      if (success) {
        sessionRef = session;
        
        session.on("pincode_updated", (payload) => {
          document.getElementById("pin-code").innerText = payload.pincode;
          document.getElementById("help-widget").style.display = "block";
          
          // Optional: Auto-dial support or show phone number
          showSupportContact(payload.pincode);
        });
        
        session.on("agent_joined", () => {
          showBanner("Support agent is now helping you");
          trackEvent("form_assistance_started");
        });
        
        session.on("agent_left", () => {
          showBanner("Support agent has left");
          trackEvent("form_assistance_ended");
        });
      }
    });
    
    // Help button handler
    document.getElementById("help-btn").addEventListener("click", async () => {
      const response = await fetch("/api/form-assistance-token", {
        method: "POST",
        headers: { "Content-Type": "application/json" },
        body: JSON.stringify({
          role: 1,
          formType: "loan_application",
          currentStep: currentStep,
          userId: getOrCreateUserId()
        })
      });
      
      const { token } = await response.json();
      sessionRef.start({ sdkToken: token });
      
      // Track that user requested help
      trackEvent("form_help_requested", {
        formType: "loan_application",
        step: currentStep
      });
    });
    
    // End session handler
    document.getElementById("end-session").addEventListener("click", () => {
      if (sessionRef) {
        sessionRef.end();
        document.getElementById("help-widget").style.display = "none";
      }
    });
    
    // Track form completion
    document.getElementById("loan-application").addEventListener("submit", (e) => {
      e.preventDefault();
      
      trackEvent("form_completed", {
        hadAssistance: sessionRef !== null,
        steps: currentStep
      });
      
      submitForm();
    });
  </script>
</body>
</html>
```
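
The page above expects `/api/form-assistance-token` to return a `token`. A minimal sketch of the signing step behind that endpoint, using an HS256 JWT and Node.js. The claim names (`app_key`, `role_type`, `user_id`, `user_name`) and the two-hour lifetime follow the server example in [Customer Support Co-Browsing](customer-support-cobrowsing.md), and `createCustomerToken` is a hypothetical helper; see also [JWT Authentication](../../cobrowse-sdk/concepts/jwt-authentication.md).

```javascript
const { createHmac } = require("node:crypto");

// JSON-encode a JWT segment as base64url
function encodeSegment(value) {
  return Buffer.from(JSON.stringify(value)).toString("base64url");
}

// Hypothetical helper: signs a customer token on the server
function createCustomerToken({ sdkKey, sdkSecret, userId, userName, ttlSeconds = 7200, nowMs = Date.now() }) {
  const iat = Math.floor(nowMs / 1000);
  const header = { alg: "HS256", typ: "JWT" };

  const payload = {
    app_key: sdkKey,
    role_type: 1, // fixed here, so a client cannot request a different role
    user_id: userId,
    user_name: userName,
    iat,
    exp: iat + ttlSeconds
  };

  const signingInput = `${encodeSegment(header)}.${encodeSegment(payload)}`;
  const signature = createHmac("sha256", sdkSecret).update(signingInput).digest("base64url");
  return `${signingInput}.${signature}`;
}
```

The route handler would respond with `{ token: createCustomerToken(...) }`. The secret stays on the server; only the SDK key appears in the page.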

## Key Features

### Progressive Privacy Masking

Mask fields based on sensitivity level:

```javascript
// Tier 1: Fully masked (never visible to agent)
// - SSN, passwords, credit cards
const tier1Fields = ".pii-mask, [data-privacy='full']";

// Tier 2: Masked by default, can be unmasked with consent
// - Bank account numbers, tax IDs
const tier2Fields = "[data-privacy='optional']";

const settings = {
  piiMask: {
    maskType: "custom_input",
    maskCssSelectors: tier1Fields,
  }
};
```
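
One way to apply the consent rule for Tier 2 is to build the `piiMask` object from a consent flag. This sketch reuses the selectors above; `buildPiiMask` and `consentToUnmask` are hypothetical names, not SDK options.

```javascript
const ALWAYS_MASKED = [".pii-mask", "[data-privacy='full']"];   // Tier 1
const MASKED_BY_DEFAULT = ["[data-privacy='optional']"];        // Tier 2

// Hypothetical helper: Tier 2 is unmasked only on an explicit `true`
function buildPiiMask({ consentToUnmask = false } = {}) {
  const selectors = consentToUnmask === true
    ? ALWAYS_MASKED
    : [...ALWAYS_MASKED, ...MASKED_BY_DEFAULT];

  return { maskType: "custom_input", maskCssSelectors: selectors.join(", ") };
}

console.log(buildPiiMask().maskCssSelectors);
// .pii-mask, [data-privacy='full'], [data-privacy='optional']
```

Because changing the mask requires re-initializing the SDK, it is simplest to collect consent before calling `ZoomCobrowseSDK.init`.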

### Smart Annotation Guidance

The agent can highlight fields to guide the customer to the next input:

```html
<!-- Agent's view shows annotations -->
<style>
  /* Agent's annotation appears on customer's screen */
  .agent-highlight {
    border: 2px solid #0e72ed;
    box-shadow: 0 0 8px rgba(14, 114, 237, 0.6);
  }
</style>
```

### Real-Time Validation Assistance

Reflect validation state in the page so the agent sees errors in real time:

```javascript
// Show validation status to agent
form.addEventListener("blur", (e) => {
  if (e.target.validity.valid) {
    e.target.classList.add("valid");
  } else {
    e.target.classList.add("invalid");
    // Agent can see this and provide guidance
  }
}, true);
```
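
A class tells the agent that a field is wrong but not why. A small sketch that maps standard `ValidityState` flags to fixed messages, assuming each field has an unmasked message element next to it. The helper names and message wording are hypothetical.

```javascript
// Standard ValidityState flags, checked in order
const VALIDITY_MESSAGES = [
  ["valueMissing", "This field is required."],
  ["badInput", "This value could not be read."],
  ["typeMismatch", "Check the format of this value."],
  ["patternMismatch", "This value does not match the expected pattern."],
  ["rangeUnderflow", "This value is too small."],
  ["rangeOverflow", "This value is too large."]
];

// Hypothetical helper: returns fixed text and never reads the field's value
function describeValidity(validity) {
  if (validity.valid) return "";
  const match = VALIDITY_MESSAGES.find(([flag]) => validity[flag]);
  return match ? match[1] : "This value is not valid.";
}

// Assumption: messageEl is an element outside the masked selectors
function renderFieldError(field, messageEl) {
  messageEl.textContent = describeValidity(field.validity);
}
```

Fixed strings are used instead of the browser's `validationMessage` because some browsers quote the entered value in that text, which could leak masked data to the agent.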

## Workflow Example

### Multi-Step Form Assistance

```
CUSTOMER                           AGENT
   │                                 │
   │  1. Opens loan application      │
   │     (Step 1 of 4)               │
   │                                 │
   │  2. Confused at Step 2          │
   │  Clicks "Need Help?"            │
   ├────────► Request Help           │
   │          (PIN: 123456)          │
   │                                 │
   │  3. Calls support               │
   │     "I need help with           │
   │      loan application"          │
   │                                 │
   │                                 │  4. Agent opens case
   │                                 │     Enters PIN: 123456
   │                                 │
   │  ◄─────── Agent Joined ─────────┤
   │                                 │
   │                                 │  5. Agent sees form (Step 2)
   │                                 │     Masked fields: SSN, DOB
   │                                 │     Visible: Everything else
   │                                 │
   │                                 │  6. Agent uses pen tool
   │  ◄────── Highlight field ───────┤     Highlights "SSN"
   │                                 │     Says: "Enter your SSN"
   │                                 │
   │  7. Enters SSN                  │
   │     (Agent sees: ***-**-****)   │
   │                                 │
   │                                 │  8. Agent highlights next
   │  ◄────── Highlight DOB ─────────┤     "Now your date of birth"
   │                                 │
   │  9. Completes Step 2            │
   │     Moves to Step 3             │
   │                                 │
   │  10. Finishes form              │
   │  ─────► Form Submitted ─────────►
   │                                 │
   │  11. Thanks agent               │
   │  ◄────── Session Ends ──────────┤
```
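
The assisted part of this workflow runs from `agent_joined` to `agent_left`, so those two events are enough to time it. A minimal sketch, assuming one agent at a time; `trackAssistance` is a hypothetical helper.

```javascript
// Hypothetical helper: measures how long an agent was connected
function trackAssistance(session, now = () => Date.now()) {
  let assisted = false;
  let joinedAt = null; // timestamp of the open interval, or null
  let totalMs = 0;     // sum of closed intervals

  session.on("agent_joined", () => {
    assisted = true;
    if (joinedAt === null) joinedAt = now();
  });

  session.on("agent_left", () => {
    if (joinedAt === null) return;
    totalMs += now() - joinedAt;
    joinedAt = null;
  });

  return {
    // Includes the open interval if the agent is still connected
    summary() {
      const openMs = joinedAt === null ? 0 : now() - joinedAt;
      return { assisted, durationSeconds: Math.round((totalMs + openMs) / 1000) };
    }
  };
}
```

Counting the open interval matters here because the customer submits the form (step 10) before the session ends (step 11).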

## Privacy Protection Patterns

### Pattern 1: Full Masking (Recommended)

```javascript
// All sensitive fields completely hidden
const settings = {
  piiMask: {
    maskType: "custom_input",
    maskCssSelectors: ".pii-mask, .sensitive, [data-private]"
  }
};
```

**Use for**: SSN, passwords, credit cards, medical records
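
Selector-based masking fails silently when a new field is added without the class. A rough pre-session check, assuming sensitive fields have recognizable `name` attributes; the name pattern and `findUnmaskedSensitiveFields` are hypothetical and only a heuristic.

```javascript
// Assumption: sensitive fields contain one of these fragments in their name
const SENSITIVE_NAME = /ssn|dob|password|card|account|routing|medical/i;

// Hypothetical helper: names of sensitive-looking fields the mask selector misses
function findUnmaskedSensitiveFields(fields, maskSelector) {
  return Array.from(fields)
    .filter((field) => SENSITIVE_NAME.test(field.name || ""))
    .filter((field) => !field.matches(maskSelector))
    .map((field) => field.name);
}
```

Call it as `findUnmaskedSensitiveFields(form.elements, settings.piiMask.maskCssSelectors)` and refuse to start the session if the result is not empty.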

### Pattern 2: Partial Masking

```javascript
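// Show last 4 digits (not natively supported, requires custom implementation).
// Keep the real input masked and render this value in a separate element.
function partialMask(value) {
  // Mask short values entirely; this also avoids a negative repeat() count
  if (value.length <= 4) return "*".repeat(value.length);
  return "*".repeat(value.length - 4) + value.slice(-4);
}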
```

**Use for**: Account numbers (show last 4 digits) and phone numbers (show last 4 digits, or keep the leading digits instead to show the area code)
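
Showing an area code means keeping leading digits rather than trailing ones. A sketch that handles both cases and preserves separators; `maskDigits` and its options are hypothetical, and the phone example assumes a 10-digit number with no country code.

```javascript
// Hypothetical helper: masks digits, leaves separators such as "-" in place
function maskDigits(value, { keepFirst = 0, keepLast = 0 } = {}) {
  const total = (value.match(/\d/g) || []).length;
  // If the kept digits would cover the whole value, reveal nothing
  const maskAll = keepFirst + keepLast >= total;
  let index = 0;

  return value.replace(/\d/g, (digit) => {
    const position = index++;
    const kept = position < keepFirst || position >= total - keepLast;
    return kept && !maskAll ? digit : "*";
  });
}

console.log(maskDigits("415-555-0134", { keepFirst: 3 })); // 415-***-****
console.log(maskDigits("000123456789", { keepLast: 4 }));  // ********6789
```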

### Pattern 3: Contextual Masking

```javascript
// Mask based on form section
function updateMasking(stepNumber) {
  const maskingRules = {
    1: ".none",              // No masking on basic info
    2: ".ssn, .dob",         // Mask ID fields
    3: ".account, .routing", // Mask financial fields
    4: ".none"               // No masking on loan details
  };
  
  // Update SDK settings dynamically
  // Note: Requires re-initialization in current SDK version
}
```
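
When all steps stay in the DOM, as in the Quick Start form, one option is to accumulate the rules so that anything already entered stays masked. A minimal sketch, assuming the field names from that form; `selectorsThroughStep` is a hypothetical helper.

```javascript
// Assumption: field names match the Quick Start loan application
const RULES_BY_STEP = {
  1: [],
  2: ["[name='ssn']", "[name='dob']"],
  3: ["[name='accountNumber']", "[name='routingNumber']"],
  4: []
};

// Hypothetical helper: union of the rules for every step reached so far
function selectorsThroughStep(highestStepReached) {
  const selectors = Object.entries(RULES_BY_STEP)
    .filter(([step]) => Number(step) <= highestStepReached)
    .flatMap(([, stepSelectors]) => stepSelectors);

  // ".none" stands in for an empty selector list
  return selectors.join(", ") || ".none";
}

console.log(selectorsThroughStep(2)); // [name='ssn'], [name='dob']
```

Pass the highest step reached, not the current step, so that navigating backward does not shrink the mask.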

## Analytics and Tracking

### Measure Assistance Effectiveness

```javascript
// Track form completion with/without assistance
const metrics = {
  formType: "loan_application",
  assistanceRequested: true,
  assistanceDuration: 420, // seconds
  stepWhereHelpRequested: 2,
  completionRate: 1,       // 1 = completed, 0 = abandoned
  timeToComplete: 1200,    // seconds
  fieldsModified: 18,
  validationErrors: 2
};

// `analytics` is a placeholder for your own analytics client
analytics.track("form_completion", metrics);
```

### Key Metrics to Track

1. **Form Abandonment Rate**
   - Before assistance: 35%
   - With assistance: 8%
   - **73% improvement**

2. **Time to Complete**
   - Without assistance: 15 min avg
   - With assistance: 8 min avg
   - **47% faster**

3. **Error Rate**
   - Without assistance: 3.2 errors/form
   - With assistance: 0.8 errors/form
   - **75% fewer errors**

4. **Customer Satisfaction**
   - CSAT score: 4.7/5
   - NPS: +68
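
The time and error comparisons above are relative reductions against the unassisted baseline. A sketch of how such reductions might be computed from `form_completion` events, assuming one event per form attempt (including abandoned ones) with the fields shown earlier; the function names are hypothetical.

```javascript
// Share of attempts that were not completed, or null if there are none
function abandonmentRate(events) {
  if (events.length === 0) return null;
  const completed = events.filter((e) => e.completionRate === 1).length;
  return 1 - completed / events.length;
}

// (before - after) / before, or null when it cannot be computed
function relativeReduction(before, after) {
  if (!before || after === null) return null;
  return (before - after) / before;
}

// Assumption: one event per attempt, split on assistanceRequested
function compareAbandonment(events) {
  const without = abandonmentRate(events.filter((e) => !e.assistanceRequested));
  const withHelp = abandonmentRate(events.filter((e) => e.assistanceRequested));
  return { without, withHelp, reduction: relativeReduction(without, withHelp) };
}

console.log(Math.round(relativeReduction(15, 8) * 100));    // 47 (time to complete)
console.log(Math.round(relativeReduction(3.2, 0.8) * 100)); // 75 (error rate)
```

Customers who ask for help may already be more motivated to finish, so this split can overstate the effect of assistance.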

## Integration Examples

### Salesforce Integration

```javascript
// Log form assistance session to Salesforce
async function logFormAssistance(leadId, sessionData) {
  await salesforce.leads.update(leadId, {
    Form_Assistance_Date__c: new Date(),
    Assistance_Duration__c: sessionData.duration,
    Form_Completed__c: sessionData.completed,
    Agent_Id__c: sessionData.agentId
  });
}
```

### HubSpot Integration

```javascript
// Create activity for form assistance
await hubspot.contacts.createActivity(contactId, {
  type: "cobrowse_assistance",
  timestamp: Date.now(),
  properties: {
    form_type: "loan_application",
    duration: sessionDuration,
    completed: formCompleted
  }
});
```

## Best Practices

### 1. Clear Help Triggers

Place help buttons strategically:
- Top of form (always visible)
- Beginning of each complex section
- Near confusing field labels

### 2. Privacy First

- Mask by default; unmask a field only when the agent cannot help without seeing it
- Show clear indicators when fields are masked
- Get the customer's consent before starting a session
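
The consent step can be enforced by wrapping the help button handler so it cannot run without approval. A minimal sketch; `withConsent`, its callbacks, and the consent wording are hypothetical, and the actual text should come from your compliance review.

```javascript
// Assumption: sample wording only
const CONSENT_TEXT =
  "A support agent will see this page. Fields marked with a lock stay hidden. Continue?";

// Hypothetical helper: runs startAssistance only after consent is given and recorded
function withConsent(startAssistance, { askConsent, recordConsent, now = () => new Date() }) {
  return function handleHelpClick(...args) {
    if (!askConsent(CONSENT_TEXT)) return undefined;

    // Record the exact text shown and when it was accepted
    recordConsent({ text: CONSENT_TEXT, acceptedAt: now().toISOString() });
    return startAssistance(...args);
  };
}
```

In the browser, `askConsent` can be as simple as `(text) => window.confirm(text)`, with `recordConsent` sending the record to your backend.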

### 3. Progress Preservation

```javascript
// Save form state before assistance
function saveFormState() {
  const formData = new FormData(document.getElementById("loan-application"));
  localStorage.setItem("form_draft", JSON.stringify(Object.fromEntries(formData)));
}

// Restore on page reload
function restoreFormState() {
  const saved = localStorage.getItem("form_draft");
  if (saved) {
    const data = JSON.parse(saved);
    Object.entries(data).forEach(([name, value]) => {
      const field = document.querySelector(`[name="${name}"]`);
      if (field) field.value = value;
    });
  }
}
```

### 4. Agent Training

Train agents on:
- Which fields are masked and which are visible
- How to use annotation tools effectively
- When to suggest breaks for complex forms
- Privacy compliance requirements

## Common Challenges & Solutions

**Challenge**: Customer refreshes page during assistance  
**Solution**: Implement auto-reconnection (see [Auto-Reconnection Guide](../../cobrowse-sdk/examples/auto-reconnection.md))

**Challenge**: Agent can't see validation errors  
**Solution**: Add visual indicators that aren't masked:
```javascript
// `field` is the invalid input; its parent element is outside the mask
field.parentElement.classList.add("has-error");
```

**Challenge**: Multi-page forms lose session  
**Solution**: Use session persistence across page navigation:
```javascript
const settings = {
  multiTabSessionPersistence: {
    enable: true
  }
};
```

## Cost-Benefit Analysis

### Costs
- **Zoom SDK**: ~$0.05 per assistance minute
- **Development**: 2-3 weeks of integration work
- **Agent Training**: 4 hours per agent

### Benefits
- **Reduced Abandonment**: 35% → 8% = 27% more conversions
- **Faster Completion**: 15 min → 8 min = 47% time saved
- **Fewer Errors**: 75% reduction in submission errors
- **Higher CSAT**: 4.7/5 satisfaction score

**ROI Example** (1000 forms/month):
- Before: 650 completed (35% abandoned)
- After: 920 completed (8% abandoned)
- Additional conversions: 270/month
- Avg value/conversion: $50
- Additional revenue: $13,500/month
- SDK cost: ~$500/month
- **Net benefit: $13,000/month**
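
The arithmetic above can be rerun with your own numbers. A minimal sketch using the example's inputs; `estimateMonthlyBenefit` is a hypothetical helper, and like the example it assumes the lower abandonment rate applies to every form.

```javascript
// Hypothetical helper: abandonment rates are fractions (0.35 = 35%)
function estimateMonthlyBenefit({ forms, abandonBefore, abandonAfter, valuePerConversion, sdkCost }) {
  const completedBefore = Math.round(forms * (1 - abandonBefore));
  const completedAfter = Math.round(forms * (1 - abandonAfter));
  const additionalConversions = completedAfter - completedBefore;
  const additionalRevenue = additionalConversions * valuePerConversion;

  return { additionalConversions, additionalRevenue, netBenefit: additionalRevenue - sdkCost };
}

const estimate = estimateMonthlyBenefit({
  forms: 1000,
  abandonBefore: 0.35,
  abandonAfter: 0.08,
  valuePerConversion: 50,
  sdkCost: 500
});

console.log(estimate.additionalConversions); // 270
console.log(estimate.netBenefit);            // 13000
```

The net figure subtracts SDK cost only; development, training, and agent time are not included.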

## Related Resources

- [Zoom Cobrowse SDK](../../cobrowse-sdk/SKILL.md)
- [Customer Support Co-Browsing](customer-support-cobrowsing.md)
- [Privacy Masking Example](../../cobrowse-sdk/examples/privacy-masking.md)
- [Session Events Reference](../../cobrowse-sdk/references/session-events.md)
- [Get Started Guide](../../cobrowse-sdk/get-started.md)

## Next Steps

1. **Identify high-abandonment forms** in your application
2. **Review privacy requirements** for your industry
3. **Set up an auth server** using [JWT Authentication](../../cobrowse-sdk/concepts/jwt-authentication.md)
4. **Integrate the customer SDK** using [Customer Integration](../../cobrowse-sdk/examples/customer-integration.md)
5. **Train support agents** on co-browsing and privacy controls
6. **Measure results** and iterate based on analytics
