# HD Video Resolution

Achieve 720p and 1080p video quality in the Zoom Web SDKs, and meet the viewport size requirements that determine the delivered resolution.

## Overview

HD video quality in Zoom SDKs depends on four factors: container/viewport size, network bandwidth, SharedArrayBuffer support, and concurrent stream limits. **Video automatically scales down if the container is smaller than the dimensions required for the target resolution.**

## Skills Needed

- **zoom-meeting-sdk** (Web)
- **zoom-video-sdk** (Web)

## Viewport Size Requirements

**Critical:** Video resolution is automatically adjusted based on the rendered container size.

### Resolution Thresholds

| Target Resolution | Minimum Container Size (px) | Bandwidth Required |
|-------------------|------------------------|-------------------|
| **360p** | 480 × 270 | 600 kbps |
| **720p** | 1280 × 720 (or 720 × 411 gallery) | 1.2-1.5 Mbps |
| **1080p** | 1920 × 1080 | 2.5-3.0 Mbps |

**Outside gallery view, a container smaller than 1280×720 will NOT get 720p video; the stream automatically scales down.**
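
The thresholds above can be sketched as a lookup that predicts the best resolution a non-gallery container can expect. `bestResolution` and `RESOLUTION_THRESHOLDS` are hypothetical names (not SDK APIs), and using the low end of each bandwidth range is an assumption.

```javascript
// Thresholds from the table, ordered highest to lowest.
// Assumption: kbps is the low end of each bandwidth range.
const RESOLUTION_THRESHOLDS = [
  { label: '1080p', width: 1920, height: 1080, kbps: 2500 },
  { label: '720p', width: 1280, height: 720, kbps: 1200 },
  { label: '360p', width: 480, height: 270, kbps: 600 }
];

// Hypothetical helper: returns the first tier whose size AND bandwidth
// minimums are met, or null if even 360p is out of reach.
function bestResolution(width, height, availableKbps) {
  const match = RESOLUTION_THRESHOLDS.find(
    (t) => width >= t.width && height >= t.height && availableKbps >= t.kbps
  );
  return match ? match.label : null;
}

console.log(bestResolution(1280, 720, 1500));  // 720p
console.log(bestResolution(1920, 1080, 1500)); // 720p (limited by bandwidth)
console.log(bestResolution(1279, 720, 3000));  // 360p (limited by width)
```

A container that misses a threshold by a single pixel drops a full tier in this model, so account for borders and padding when sizing it.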

### Meeting SDK Component View Constraints

| View Type | Minimum | Maximum | Aspect Ratio |
|-----------|---------|---------|--------------|
| **Speaker** | 240 × 135 | 1440 × 810 | 16:9 |
| **Gallery** | 720 × 411 | 1440 × 720 | 16:9 |
| **Ribbon** | 240 × 135 | 316 × 720 | Variable |
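
A minimal sketch that clamps a requested size to these limits before you hand it to Component View. `clampViewSize` and `VIEW_LIMITS` are hypothetical names, and clamping each axis independently is an assumption rather than documented SDK behavior.

```javascript
// Component View limits from the table, in pixels.
const VIEW_LIMITS = {
  speaker: { min: { width: 240, height: 135 }, max: { width: 1440, height: 810 } },
  gallery: { min: { width: 720, height: 411 }, max: { width: 1440, height: 720 } },
  ribbon: { min: { width: 240, height: 135 }, max: { width: 316, height: 720 } }
};

const clamp = (value, low, high) => Math.min(Math.max(value, low), high);

// Hypothetical helper. Assumption: width and height are clamped independently.
function clampViewSize(view, { width, height }) {
  const limits = VIEW_LIMITS[view];
  if (!limits) throw new Error(`Unknown view: ${view}`);
  return {
    width: clamp(width, limits.min.width, limits.max.width),
    height: clamp(height, limits.min.height, limits.max.height)
  };
}

console.log(clampViewSize('speaker', { width: 1920, height: 1080 }));
// { width: 1440, height: 810 }
```

As the example shows, a 1920 × 1080 request does not fit within the speaker view maximum. Independent clamping can also change the aspect ratio, so recompute the height if you need exact 16:9.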

### Recommended Sizes for HD

```javascript
// For 720p in speaker view
const speakerContainer = {
  width: 1280,
  height: 720
};

// For 720p in gallery view (minimum)
const galleryContainer = {
  width: 720,
  height: 411
};

// For 1080p (speaker view only; exceeds the 1440 × 810 Component View maximum)
const fullHDContainer = {
  width: 1920,
  height: 1080
};
```

## Concurrent Stream Limits

**Video SDK enforces strict concurrent HD limits:**

| Resolution | Concurrent Limit | Notes |
|------------|------------------|-------|
| **720p** | **Max 2 streams** | Attempting 3rd results in `Errors_Wrong_Usage` |
| **1080p** | **Only 1 stream** | Only one 1080p video can be rendered at a time |

### Recommended Quality by View

| View Type | Active Speaker | Other Participants |
|-----------|----------------|-------------------|
| **Speaker View** | 720p or 1080p | 180p |
| **Gallery (3×3)** | 360p | 360p |
| **Gallery (5×5)** | 180p | 180p |
| **Small thumbnails** | 180p | 180p |
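
These recommendations can be sketched as a per-tile lookup. `recommendedQuality` and its options are hypothetical, and treating any gallery with more than nine tiles as the 5×5 case is an assumption.

```javascript
// Hypothetical helper mapping a layout to the recommended quality for one tile.
function recommendedQuality(view, options = {}) {
  const { isActiveSpeaker = false, tileCount = 1, preferFullHd = false } = options;
  switch (view) {
    case 'speaker':
      // Only the active speaker gets HD; everyone else stays at 180p.
      if (!isActiveSpeaker) return '180p';
      return preferFullHd ? '1080p' : '720p';
    case 'gallery':
      // Assumption: up to 9 tiles is the 3×3 case, more is the 5×5 case.
      return tileCount <= 9 ? '360p' : '180p';
    case 'thumbnail':
      return '180p';
    default:
      throw new Error(`Unknown view: ${view}`);
  }
}

console.log(recommendedQuality('speaker', { isActiveSpeaker: true })); // 720p
console.log(recommendedQuality('gallery', { tileCount: 25 }));         // 180p
```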

## SharedArrayBuffer (SAB) Requirement

### Features Requiring SAB

| Feature | SAB Required |
|---------|--------------|
| **Sending 720p video** | ✅ Yes |
| **Virtual Background** | ✅ Yes |
| **Gallery view (multiple videos)** | ✅ Yes |
| **Background noise suppression** | ✅ Yes |

### Enabling SharedArrayBuffer

SAB requires cross-origin isolation. Serve the page that hosts the SDK with these response headers:

```http
Cross-Origin-Opener-Policy: same-origin
Cross-Origin-Embedder-Policy: require-corp
```

**Express.js example:**
```javascript
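const express = require('express');
const app = express();

// Register before routes and static handlers so every response gets the headers
app.use((req, res, next) => {
  res.setHeader('Cross-Origin-Opener-Policy', 'same-origin');
  res.setHeader('Cross-Origin-Embedder-Policy', 'require-corp');
  next();
});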
```

**Nginx example:**
```nginx
add_header Cross-Origin-Opener-Policy same-origin;
add_header Cross-Origin-Embedder-Policy require-corp;
```
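
**Verifying the headers:** a minimal sketch for confirming that a deployed page actually sends both headers, assuming Node.js 18+ (for the global `fetch`) and a server that answers `HEAD` requests. `missingIsolationHeaders` and `checkIsolation` are hypothetical helpers.

```javascript
// Header values required for cross-origin isolation (from above).
const REQUIRED_HEADERS = {
  'cross-origin-opener-policy': 'same-origin',
  'cross-origin-embedder-policy': 'require-corp'
};

// Hypothetical helper: lists required headers that are absent or wrong.
// Parameters after ";" (such as report-to) are ignored.
function missingIsolationHeaders(headers) {
  return Object.entries(REQUIRED_HEADERS)
    .filter(([name, expected]) => {
      const actual = (headers.get(name) ?? '').split(';')[0].trim();
      return actual !== expected;
    })
    .map(([name]) => name);
}

// Hypothetical helper. Assumption: the server supports HEAD requests.
async function checkIsolation(url) {
  const response = await fetch(url, { method: 'HEAD' });
  return missingIsolationHeaders(response.headers);
}

// Usage: checkIsolation('https://your-site.com').then(console.log);
```

An empty array means both headers are present. Run it from Node.js rather than from a page on another origin, because browsers hide these headers from cross-origin `fetch` responses by default.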

### Browser Support for SAB

| Browser | Minimum Version |
|---------|-----------------|
| Chrome | 68+ |
| Edge | 79+ |
| Firefox | 79+ |
| Safari | 15.2+ (macOS), iOS 15.2+ |
| Opera | 73+ |

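**Note:** Safari (macOS and iOS) supports SAB only from 15.2 onward, and supported versions may still have limitations. Older versions are subject to the restrictions in "Impact of Missing SAB".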
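
A sketch of the version table as a check, useful for showing an "update your browser" hint. `meetsSabMinimum` is a hypothetical helper, and it assumes you already have the browser name and version string from your own detection code.

```javascript
// Minimum versions from the table.
const MIN_SAB_VERSION = {
  chrome: '68',
  edge: '79',
  firefox: '79',
  safari: '15.2',
  opera: '73'
};

// Hypothetical helper: compares major, then minor, as integers so that
// "15.10" correctly ranks above "15.2".
function meetsSabMinimum(browser, version) {
  const required = MIN_SAB_VERSION[browser];
  if (!required) return false; // Assumption: treat unlisted browsers as unsupported
  const [major, minor = 0] = version.split('.').map(Number);
  const [reqMajor, reqMinor = 0] = required.split('.').map(Number);
  return major > reqMajor || (major === reqMajor && minor >= reqMinor);
}

console.log(meetsSabMinimum('safari', '15.1')); // false
console.log(meetsSabMinimum('safari', '16.0')); // true
```

A supported version is not sufficient by itself: the page must also be cross-origin isolated, so gate features on runtime detection.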

### Impact of Missing SAB

Without SharedArrayBuffer:
- Max sending resolution: **360p**
- No virtual background
- Limited to single video rendering
- No background noise suppression
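
The restrictions above can be sketched as feature flags, so the UI hides controls that would not work. `mediaFeatures` and its field names are hypothetical; `SharedArrayBuffer` and `crossOriginIsolated` are standard browser globals.

```javascript
// Hypothetical helper: derives UI feature flags from SAB availability.
// `env` defaults to the global object and can be replaced in tests.
function mediaFeatures(env = globalThis) {
  const sab =
    typeof env.SharedArrayBuffer === 'function' && env.crossOriginIsolated === true;
  return {
    canSend720p: sab,        // without SAB, sending is capped at 360p
    virtualBackground: sab,
    multipleVideos: sab,     // without SAB, only one video is rendered
    noiseSuppression: sab
  };
}

// Simulate a page served without COOP/COEP headers
console.log(mediaFeatures({ crossOriginIsolated: false }).canSend720p); // false
```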

## Video SDK Configuration

### Enable HD Video Capture

```javascript
// Start video with HD enabled
await stream.startVideo({
  hd: true,           // Enable 720p
  fullHd: true,       // Enable 1080p (if supported)
  captureWidth: 1280,
  captureHeight: 720
});
```

### Subscribe to Specific Quality

```javascript
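import { VideoQuality } from '@zoom/videosdk';

// VideoQuality enum values:
// Video_90P = 0
// Video_180P = 1
// Video_360P = 2
// Video_720P = 3
// Video_1080P = 4

// Attach video at a specific quality, then add the returned element to the page
const player = await stream.attachVideo(userId, VideoQuality.Video_720P);
document.querySelector('video-player-container').appendChild(player);

// Or draw to a canvas: renderVideo(canvas, userId, width, height, x, y, quality)
await stream.renderVideo(canvas, userId, 1280, 720, 0, 0, VideoQuality.Video_720P);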
```

### Check Device Capabilities

```javascript
// Check if device supports HD
const capabilities = await stream.getVideoCapabilities();
console.log('Max resolution:', capabilities.maxResolution);
console.log('HD supported:', capabilities.hdSupported);
```
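
A minimal sketch that feeds the capability result and SAB availability into the `startVideo` options, so HD is only requested when both allow it. `buildCaptureOptions` and its inputs are hypothetical; the returned option names are the ones used under "Enable HD Video Capture".

```javascript
// Hypothetical helper: keeps the HD flags and capture size consistent.
function buildCaptureOptions({ hdSupported, sabAvailable, wantFullHd = false }) {
  // Without device support or SAB, do not request HD at all.
  if (!hdSupported || !sabAvailable) {
    return { hd: false, fullHd: false };
  }
  // Assumption: the caller only sets wantFullHd when 1080p is supported.
  if (wantFullHd) {
    return { hd: true, fullHd: true, captureWidth: 1920, captureHeight: 1080 };
  }
  return { hd: true, fullHd: false, captureWidth: 1280, captureHeight: 720 };
}

const captureOptions = buildCaptureOptions({ hdSupported: true, sabAvailable: true });
console.log(captureOptions.captureHeight); // 720
// Usage: await stream.startVideo(captureOptions);
```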

## Meeting SDK Configuration

### Component View HD

```javascript
ZoomMtg.init({
  leaveUrl: 'https://your-site.com',
  disablePreview: false,
  videoResolution: '720p',  // or '1080p'
  success: () => {
    console.log('Init success');
  }
});
```

### Responsive Container Setup

```html
<div id="zoom-container" style="width: 100%; max-width: 1280px; aspect-ratio: 16/9;">
  <!-- SDK renders here -->
</div>
```

```javascript
// Ensure container meets minimum size for HD
const container = document.getElementById('zoom-container');
const rect = container.getBoundingClientRect();

if (rect.width < 1280 || rect.height < 720) {
  console.warn('Container too small for 720p - video will be downscaled');
}
```

## WebRTC vs WebAssembly Mode

| Mode | Characteristics |
|------|-----------------|
| **WebRTC** (Primary, SDK v2+) | Enhanced performance, adaptive bitrate, better congestion control |
| **WebAssembly** (Fallback) | Custom Zoom codec, more reliable 720p, supports virtual backgrounds |

SDK v2 and later select the mode automatically based on network and device conditions.

## Account Requirements (Zoom Meetings)

For **Group HD** in Zoom Meetings (these requirements do not describe the SDKs):

| Requirement | 720p | 1080p |
|-------------|------|-------|
| Max video participants | 2 | 2 |
| Full-screen mode | Required | Required |
| Active speaker mode | Required | Required |
| CPU | Minimum specs | i7 Quad Core+ |
| Bandwidth | 1.5 Mbps | 3.0 Mbps |
| Mobile support | ❌ No | ❌ No |

**Key:** If a third participant turns video on, quality reverts to standard definition.
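
The Group HD requirements can be sketched as a single eligibility check. `groupHdResolution` and its fields are hypothetical; it assumes the device meets the minimum CPU specs, returns standard definition (SD) when a third participant turns video on, and returns `null` when any other requirement is unmet.

```javascript
// Hypothetical helper encoding the Group HD requirements table.
function groupHdResolution(meeting) {
  const { videoParticipants, fullScreen, activeSpeaker, mobile, i7QuadCore, mbps } = meeting;

  // A third participant with video on reverts quality to standard definition
  if (videoParticipants > 2) return 'SD';

  // Other requirements shared by 720p and 1080p
  const eligible = fullScreen && activeSpeaker && !mobile;
  if (!eligible) return null; // Group HD requirements not met

  if (i7QuadCore && mbps >= 3.0) return '1080p';
  if (mbps >= 1.5) return '720p'; // Assumption: minimum CPU specs are met
  return null; // Group HD bandwidth not met
}

const oneOnOne = {
  videoParticipants: 2,
  fullScreen: true,
  activeSpeaker: true,
  mobile: false,
  i7QuadCore: true,
  mbps: 3.0
};

console.log(groupHdResolution(oneOnOne));                              // 1080p
console.log(groupHdResolution({ ...oneOnOne, videoParticipants: 3 })); // SD
```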

## Best Practices

### 1. Size Your Container Correctly

```javascript
function ensureHDContainer(container, targetResolution = 720) {
  const minWidth = targetResolution === 1080 ? 1920 : 1280;
  const minHeight = targetResolution === 1080 ? 1080 : 720;
  
  container.style.minWidth = `${minWidth}px`;
  container.style.minHeight = `${minHeight}px`;
  container.style.aspectRatio = '16/9';
}
```

### 2. Handle Window Resize

```javascript
window.addEventListener('resize', () => {
  const container = document.getElementById('zoom-container');
  const rect = container.getBoundingClientRect();
  
  // Adjust quality based on available space
  if (rect.width >= 1920 && rect.height >= 1080) {
    stream.attachVideo(userId, VideoQuality.Video_1080P);
  } else if (rect.width >= 1280 && rect.height >= 720) {
    stream.attachVideo(userId, VideoQuality.Video_720P);
  } else {
    stream.attachVideo(userId, VideoQuality.Video_360P);
  }
});
```

### 3. Check SAB Support

```javascript
function checkSABSupport() {
  if (typeof SharedArrayBuffer === 'undefined') {
    console.warn('SharedArrayBuffer not available - HD features limited');
    return false;
  }
  
  // Check if cross-origin isolated
  if (!crossOriginIsolated) {
    console.warn('Not cross-origin isolated - SAB may not work');
    return false;
  }
  
  return true;
}
```

### 4. Limit Concurrent HD Streams

```javascript
const MAX_720P_STREAMS = 2;
let current720pCount = 0;

async function subscribeToVideo(userId, preferredQuality) {
  let quality = preferredQuality;
  
  if (quality === VideoQuality.Video_720P) {
    if (current720pCount >= MAX_720P_STREAMS) {
      console.warn('Max 720p streams reached, using 360p');
      quality = VideoQuality.Video_360P;
    } else {
      current720pCount++;
    }
  }
  
  await stream.attachVideo(userId, quality);
}
```

### 5. Maintain 16:9 Aspect Ratio

```css
.video-container {
  position: relative;
  width: 100%;
  padding-bottom: 56.25%; /* 16:9 aspect ratio */
}

.video-container canvas,
.video-container video {
  position: absolute;
  top: 0;
  left: 0;
  width: 100%;
  height: 100%;
}
```

## Troubleshooting

| Issue | Cause | Solution |
|-------|-------|----------|
| Video stuck at 360p | Container too small | Resize container to ≥1280×720 |
| Video stuck at 360p | Missing SAB headers | Add COOP/COEP headers |
| 720p works, 1080p doesn't | Only one 1080p allowed | Check concurrent streams |
| HD works in dev, not prod | Different CORS headers | Verify production headers |
| Safari HD not working | SAB not supported | Check Safari version ≥15.2 |
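
The size, header, and 1080p rows can be checked at runtime. This sketch assumes your app tracks how many 1080p streams are active; `diagnoseHd` and its fields are hypothetical.

```javascript
// Hypothetical helper: returns the fixes from the table that apply.
// In the browser, pass getBoundingClientRect() sizes and window.crossOriginIsolated.
function diagnoseHd({ width, height, isolated, want1080p = false, active1080pStreams = 0 }) {
  const fixes = [];
  if (width < 1280 || height < 720) fixes.push('Resize container to at least 1280×720');
  if (!isolated) fixes.push('Add COOP/COEP headers');
  // Assumption: active1080pStreams is tracked by your app
  if (want1080p && active1080pStreams >= 1) fixes.push('Check concurrent 1080p streams');
  return fixes;
}

console.log(diagnoseHd({ width: 1280, height: 720, isolated: false }).join('; '));
// Add COOP/COEP headers
```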

## Resources

- **Video SDK HD docs**: https://developers.zoom.us/docs/video-sdk/web/video-hd/
- **Meeting SDK resizing**: https://developers.zoom.us/docs/meeting-sdk/web/component-view/resizing/
- **SharedArrayBuffer docs**: https://developers.zoom.us/docs/meeting-sdk/web/sharedarraybuffer/
- **Cross-Origin Isolation**: https://web.dev/articles/coop-coep/
