# High-Volume Meeting Platform

Design a distributed system that creates large numbers of meetings and keeps meeting state accurate under retries, webhook delay, and partial outages.

## Skills Needed

- Primary: [../../rest-api/SKILL.md](../../rest-api/SKILL.md)
- Events: [../../webhooks/SKILL.md](../../webhooks/SKILL.md)
- Auth/token broker: [../../oauth/SKILL.md](../../oauth/SKILL.md)
- Deep implementation reference: [../references/distributed-meeting-fallback-architecture.md](../references/distributed-meeting-fallback-architecture.md)

## Architecture Summary

```text
API Gateway
  -> Command Service
      -> Idempotency Store
      -> Token Broker
      -> Zoom REST API
      -> Outbox / Queue

Webhook Ingress
  -> Signature Verification
  -> Durable Queue
  -> Projection Workers
  -> Meeting State Store

Recovery
  -> Retry Workers
  -> Reconciliation Poller
  -> DLQ Replay
```
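
The command path above depends on the idempotency store and the outbox staying consistent with each other. A minimal sketch of one way to do that, assuming both live in the same SQL database so a single transaction covers them. SQLite stands in for a shared database, and the table layout, `open_store`, `submit_create_meeting`, and the payload fields are hypothetical.

```python
import json
import sqlite3
import uuid


def open_store() -> sqlite3.Connection:
    # Assumption: in-memory SQLite stands in for a shared, durable database.
    db = sqlite3.connect(":memory:")
    db.executescript(
        """
        CREATE TABLE idempotency (
            idem_key TEXT PRIMARY KEY,
            command_id TEXT NOT NULL,
            payload TEXT NOT NULL
        );
        CREATE TABLE outbox (
            command_id TEXT PRIMARY KEY,
            payload TEXT NOT NULL,
            status TEXT NOT NULL
        );
        """
    )
    return db


def submit_create_meeting(db: sqlite3.Connection, key: str, payload: dict) -> str:
    """Hypothetical command handler: queue a create command at most once per key."""
    body = json.dumps(payload, sort_keys=True)  # canonical form for comparison
    command_id = str(uuid.uuid4())
    try:
        # Both inserts commit together or roll back together.
        with db:
            db.execute(
                "INSERT INTO idempotency VALUES (?, ?, ?)", (key, command_id, body)
            )
            db.execute(
                "INSERT INTO outbox VALUES (?, ?, 'queued')", (command_id, body)
            )
        return command_id
    except sqlite3.IntegrityError:
        # The key already exists: return the original command instead of a new one.
        existing_id, existing_body = db.execute(
            "SELECT command_id, payload FROM idempotency WHERE idem_key = ?", (key,)
        ).fetchone()
        if existing_body != body:
            raise ValueError("idempotency key reused with a different payload")
        return existing_id


db = open_store()
first = submit_create_meeting(db, "req-1", {"topic": "Standup"})
retry = submit_create_meeting(db, "req-1", {"topic": "Standup"})
print(first == retry)  # True
```

Relying on the primary-key constraint, rather than a read-then-write check, keeps two concurrent workers from queuing the same command.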

## Core Rules

1. Keep command and event planes separate.
2. Require idempotency keys on all meeting-creation requests.
3. Queue everything that touches Zoom when you need backpressure control.
4. Verify webhook signatures before durable write.
5. Reconcile state from REST when event delivery is delayed or incomplete.
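
Rule 4 can be sketched as a framework-agnostic handler that verifies first, enqueues second, and acknowledges last. It assumes Zoom's `v0` HMAC-SHA256 scheme with the `x-zm-signature` and `x-zm-request-timestamp` headers (timestamp in seconds); confirm these details against the current Zoom webhook documentation. The `handle_webhook` and `enqueue` names, the status codes, and the 300-second freshness window are hypothetical choices.

```python
import hashlib
import hmac
import time
from typing import Callable, Optional

MAX_SKEW_SECONDS = 300  # assumption: tune this window for your delivery delays


def sign(secret: str, timestamp: str, raw_body: bytes) -> str:
    # Assumed scheme: "v0=" + hex HMAC-SHA256 of "v0:{timestamp}:{body}".
    message = b"v0:" + timestamp.encode() + b":" + raw_body
    return "v0=" + hmac.new(secret.encode(), message, hashlib.sha256).hexdigest()


def handle_webhook(
    secret: str,
    headers: dict,
    raw_body: bytes,
    enqueue: Callable[[bytes], None],  # hypothetical durable-queue writer
    now: Optional[float] = None,
) -> int:
    """Return the HTTP status code to send back to the caller."""
    timestamp = headers.get("x-zm-request-timestamp", "")
    signature = headers.get("x-zm-signature", "")
    now = time.time() if now is None else now

    # Reject malformed or stale timestamps to limit replay of captured requests.
    if not (timestamp.isascii() and timestamp.isdigit()):
        return 401
    if abs(now - int(timestamp)) > MAX_SKEW_SECONDS:
        return 401

    # Constant-time comparison against a signature over the raw bytes.
    expected = sign(secret, timestamp, raw_body)
    if not hmac.compare_digest(expected.encode(), signature.encode()):
        return 401

    try:
        enqueue(raw_body)
    except OSError:
        return 503  # queue write failed, so do not acknowledge the event
    return 200


queue: list = []  # stand-in for a durable queue
body = b'{"event":"meeting.started"}'
headers = {
    "x-zm-request-timestamp": "1000",
    "x-zm-signature": sign("test-secret", "1000", body),
}
print(handle_webhook("test-secret", headers, body, queue.append, now=1010))  # 200
```

The handler signs the raw request bytes because parsing and re-serializing the JSON can change whitespace or key order and break verification.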

## Concrete Fallbacks

- `429` / `5xx` from the Zoom REST API -> retry with jitter, then queue the command for delayed retry.
- Token refresh contention -> let a single token broker refresh the token while holding a distributed lock.
- Webhook processor outage -> acknowledge a webhook only after the queue write succeeds, and replay failed events from the dead-letter queue (DLQ).
- Missing lifecycle events -> a scheduled reconciliation poller repairs the projection.
- Downstream Zoom outage -> the circuit breaker opens and create commands stay queued.
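
The first and last fallbacks can share one dispatch loop. A minimal single-process sketch, assuming exponential backoff with full jitter and a consecutive-failure circuit breaker. `CircuitBreaker`, `dispatch`, `call_zoom`, and every threshold and delay value are hypothetical; a multi-worker deployment would likely keep breaker state in a shared store.

```python
import random
import time
from typing import Callable, Optional


class CircuitBreaker:
    """Hypothetical breaker: opens after `threshold` consecutive failures."""

    def __init__(self, threshold: int = 5, cooldown: float = 30.0, clock=time.monotonic):
        self.threshold, self.cooldown, self.clock = threshold, cooldown, clock
        self.failures = 0
        self.opened_at: Optional[float] = None

    def allow(self) -> bool:
        # Closed, or open long enough that a trial call is permitted.
        if self.opened_at is None:
            return True
        return self.clock() - self.opened_at >= self.cooldown

    def record(self, ok: bool) -> None:
        if ok:
            self.failures, self.opened_at = 0, None
            return
        self.failures += 1
        if self.failures >= self.threshold:
            self.opened_at = self.clock()  # open, or re-open after a failed trial


def dispatch(
    command: dict,
    call_zoom: Callable[[dict], int],  # hypothetical: returns an HTTP status code
    breaker: CircuitBreaker,
    delayed: list,  # stand-in for the delayed-retry queue
    attempts: int = 3,
    base: float = 0.5,
    cap: float = 8.0,
    sleep=time.sleep,
) -> str:
    for attempt in range(attempts):
        if not breaker.allow():
            break  # breaker is open: skip the call and keep the command queued
        try:
            status = call_zoom(command)
        except OSError:
            status = 503  # treat network errors like a server-side failure
        if status != 429 and status < 500:
            breaker.record(ok=True)  # the API answered, so it is reachable
            return "done" if status < 400 else "rejected"
        if status >= 500:
            breaker.record(ok=False)  # rate limiting alone does not trip the breaker
        if attempt < attempts - 1:
            # Full jitter: sleep a random time up to the capped exponential delay.
            sleep(random.uniform(0, min(cap, base * 2**attempt)))
    delayed.append(command)
    return "queued"


statuses = iter([429, 503, 201])
delayed: list = []
result = dispatch(
    {"id": "cmd-1"}, lambda _: next(statuses), CircuitBreaker(), delayed,
    sleep=lambda _: None,
)
print(result)  # done
```

A `5xx` or timeout does not prove the create call failed, so it is safer to check whether the meeting already exists before re-sending a create command.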

## When to Use This

Use this pattern when:
- multiple workers or services create meetings concurrently
- you need durable event processing
- missed webhook events are unacceptable
- you need a degraded-but-safe mode during Zoom or network instability
