# Immersive Experiences

Use the Layers API to replace the standard Zoom gallery view with custom video layouts.

## Overview

The Layers API lets your app take over the meeting's video display and draw its own layout, such as a podcast, talk show, classroom, game show, or branded meeting.

## Skills Needed

- **zoom-apps-sdk** (Layers API) - Primary
- **oauth** - Authentication

## Use Case Patterns

| Pattern | Description | Key APIs |
|---------|-------------|----------|
| Podcast layout | 2-3 hosts with custom background | drawParticipant, drawImage |
| Talk show | Large host + row of guests | drawParticipant, drawImage |
| Classroom | Teacher prominent + student thumbnails | drawParticipant, drawImage |
| Game show | Custom positions with animated overlays | drawParticipant, drawImage, drawWebView |
| Branded meeting | Company background + participant positions | drawParticipant, drawImage |
| Interactive dashboard | Participants + live data panels | drawParticipant, drawWebView |
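Most of these patterns come down to computing one rectangle per participant. Here is a minimal sketch for the talk show pattern. The `talkShowLayout` helper, the 70/30 split, and the sample IDs are hypothetical, and the tile fields (`participantUUID`, `x`, `y`, `width`, `height`, `zIndex`) assume the option shape `drawParticipant` accepts, so check them against the Layers API Reference.

```javascript
// Hypothetical helper: one large host tile on top, one row of guest tiles below.
// Field names assume the drawParticipant() option shape.
function talkShowLayout(hostId, guestIds, width, height) {
  // Assumed split: the host gets 70% of the height, or all of it with no guests.
  const hostHeight = guestIds.length > 0 ? Math.round(height * 0.7) : height;
  const guestWidth = Math.floor(width / Math.max(guestIds.length, 1));

  const host = { participantUUID: hostId, x: 0, y: 0, width, height: hostHeight, zIndex: 1 };
  const guests = guestIds.map((id, i) => ({
    participantUUID: id,
    x: i * guestWidth, // guests fill the row left to right
    y: hostHeight,     // the row starts where the host tile ends
    width: guestWidth,
    height: height - hostHeight,
    zIndex: 1
  }));
  return [host, ...guests];
}

// Hypothetical IDs on a 1280x720 area.
const tiles = talkShowLayout('host-uuid', ['guest-a', 'guest-b'], 1280, 720);
```

Keeping the layout a pure function makes it easy to swap patterns (podcast, classroom) without touching the drawing code.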

## Architecture

```
Host                              Participants
────                              ────────────
Controls layout (UI panel)  -->   Receive layout via Socket.io/backend
runRenderingContext()       -->   runRenderingContext()
drawParticipant() x N       -->   drawParticipant() x N (same positions)
drawImage() (background)    -->   drawImage() (same background)
```

Each client makes its own drawing calls, so every participant must be in immersive mode and render the same layout. The host typically controls layout changes and broadcasts them through your backend (Socket.io or a plain WebSocket).
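One way to model the broadcast is sketched here, with an in-memory channel standing in for Socket.io. The message format (a `seq` counter plus tile positions as fractions of the viewport), both helpers, and the IDs are assumptions for illustration, not part of the Zoom SDK.

```javascript
// Hypothetical in-memory stand-in for the Socket.io/WebSocket backend.
function createChannel() {
  const listeners = [];
  return {
    subscribe: (listener) => listeners.push(listener),
    publish: (message) => listeners.forEach((listener) => listener(message))
  };
}

// Hypothetical client-side handler. Assumed message: { seq, tiles }, where
// tile coordinates are fractions (0 to 1) of the viewport.
function createLayoutReceiver(viewport, render) {
  let lastSeq = -1;
  return ({ seq, tiles }) => {
    if (seq <= lastSeq) return; // drop stale or duplicate messages
    lastSeq = seq;
    // Scale fractions to this client's pixel size before drawing.
    render(tiles.map((t) => ({
      participantUUID: t.participantUUID,
      x: Math.round(t.x * viewport.width),
      y: Math.round(t.y * viewport.height),
      width: Math.round(t.width * viewport.width),
      height: Math.round(t.height * viewport.height)
    })));
  };
}

// Two clients with different window sizes; render() just records the tiles here.
const channel = createChannel();
const rendered = { large: [], small: [] };
channel.subscribe(createLayoutReceiver({ width: 1280, height: 720 }, (t) => { rendered.large = t; }));
channel.subscribe(createLayoutReceiver({ width: 640, height: 360 }, (t) => { rendered.small = t; }));

// The host publishes a side-by-side layout (hypothetical IDs).
channel.publish({
  seq: 1,
  tiles: [
    { participantUUID: 'host-uuid', x: 0, y: 0, width: 0.5, height: 1 },
    { participantUUID: 'guest-uuid', x: 0.5, y: 0, width: 0.5, height: 1 }
  ]
});
```

Sending fractions instead of pixels keeps the relative positions identical when participants have different window sizes. In a real app, `render` would call `drawParticipant()` once per tile.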

## Quick Start

```javascript
import zoomSdk from '@zoom/appssdk';

await zoomSdk.config({
  capabilities: [
    'runRenderingContext', 'closeRenderingContext',
    'drawParticipant', 'clearParticipant',
    'drawImage', 'clearImage',
    'getMeetingParticipants', 'onParticipantChange'
  ],
  version: '0.16'
});

// Start immersive mode
await zoomSdk.runRenderingContext({ view: 'immersive' });

// Get the participants and lay them out
const { participants } = await zoomSdk.getMeetingParticipants();
// ... position participants with drawParticipant()
```
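The positioning step could look like this sketch, which clears the tiles from the previous render and then draws a simple grid. `createGridRenderer` is a hypothetical helper, and it uses each participant's `participantUUID` field and the `drawParticipant` and `clearParticipant` options shown in the Layers API Reference.

```javascript
// Hypothetical helper. `sdk` is the configured zoomSdk instance, passed in
// so the renderer can also run against a stub.
function createGridRenderer(sdk, width, height) {
  let drawn = new Set(); // participant IDs drawn by the previous render

  return async function render(participants) {
    const previous = [...drawn];
    drawn = new Set(participants.map((p) => p.participantUUID));

    // Near-square grid: 3 or 4 participants get 2 columns and 2 rows.
    const cols = Math.max(1, Math.ceil(Math.sqrt(participants.length)));
    const rows = Math.max(1, Math.ceil(participants.length / cols));
    const tileWidth = Math.floor(width / cols);
    const tileHeight = Math.floor(height / rows);

    // There is no in-place update: clear first, then redraw.
    await Promise.all(
      previous.map((id) => sdk.clearParticipant({ participantUUID: id }))
    );
    await Promise.all(
      participants.map((p, i) => sdk.drawParticipant({
        participantUUID: p.participantUUID,
        x: (i % cols) * tileWidth,
        y: Math.floor(i / cols) * tileHeight,
        width: tileWidth,
        height: tileHeight,
        zIndex: 1
      }))
    );
  };
}
```

Create it once with `createGridRenderer(zoomSdk, window.innerWidth, window.innerHeight)`, call it with `participants`, and call it again with a fresh `getMeetingParticipants()` result from your `onParticipantChange` handler.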

## Performance Considerations

- Pre-render backgrounds to a single canvas image
- Minimize drawImage calls during animations
- Use requestAnimationFrame for smooth transitions
- Test on lower-end hardware (not everyone has a fast machine)
- Keep zIndex values in the 0-10 range
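The first three tips can be sketched as two small helpers: one renders the background to a single canvas image up front, and the other collapses bursts of updates into at most one draw per animation frame. Both helper names, the colors, and the title text are hypothetical.

```javascript
// Hypothetical helper (browser only): compose every static background element
// on one canvas, so a single drawImage() call can display it.
function prerenderBackground(width, height, title) {
  const canvas = document.createElement('canvas');
  canvas.width = width;
  canvas.height = height;
  const ctx = canvas.getContext('2d');
  ctx.fillStyle = '#0b1f3a'; // placeholder brand color
  ctx.fillRect(0, 0, width, height);
  ctx.fillStyle = '#ffffff';
  ctx.font = '32px sans-serif';
  ctx.fillText(title, 24, 48);
  return ctx.getImageData(0, 0, width, height);
}

// Hypothetical helper: keep only the latest state and draw it once per frame.
// `schedule` defaults to requestAnimationFrame and can be replaced in tests.
function createFrameCoalescer(draw, schedule = (cb) => requestAnimationFrame(cb)) {
  let latest;
  let scheduled = false;
  return function requestDraw(state) {
    latest = state;
    if (scheduled) return; // a frame is already queued and will use `latest`
    scheduled = true;
    schedule(() => {
      scheduled = false;
      draw(latest);
    });
  };
}
```

Draw the pre-rendered background once at `zIndex` 0 (assuming `drawImage` takes an `ImageData` value), then route animated updates through `requestDraw` so intermediate states are skipped instead of queued.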

## Detailed Guides

- **[Layers Immersive Example](../../zoom-apps-sdk/examples/layers-immersive.md)** - Complete podcast layout code
- **[Layers API Reference](../../zoom-apps-sdk/references/layers-api.md)** - All drawing methods
- **[Camera Mode Example](../../zoom-apps-sdk/examples/layers-camera.md)** - Virtual camera overlays
- **Sample app**: https://github.com/zoom/zoomapps-customlayout-js

## Skill Chain

```
zoom-apps-sdk (Layers API)  -->  oauth (authorization)
     |
     v
zoom-rest-api (optional: meeting management)
```
