# In-Meeting Apps

Build apps that run inside the Zoom client during meetings.

## Overview

Create Zoom Apps that run within the Zoom meeting interface, such as polls, games, and collaboration tools that participants use during a meeting.

## Skills Needed

- **zoom-apps-sdk** - Primary skill (client-side SDK calls)
- **oauth** - Authentication
- **zoom-rest-api** - Server-side API calls (optional)

## App Types

| Type | Description | Key APIs |
|------|-------------|----------|
| Sidebar app | Panel alongside meeting | `getMeetingContext`, `shareApp` |
| Immersive app | Full-screen Layers API | `runRenderingContext`, `drawParticipant` |
| Camera mode | Virtual camera overlay | `runRenderingContext({ view: 'camera' })` |
| Collaborate | Shared state app | `startCollaborate`, `connect`, `postMessage` |
| Background app | Runs without visible UI | Events, REST API calls |
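
SDK APIs are declared up front in the `capabilities` array passed to `zoomSdk.config()`. A minimal sketch of deriving that array from the table above, assuming an app may combine several types. `CAPABILITIES_BY_TYPE` and `capabilitiesFor` are hypothetical names, and a real app will usually need more capabilities than the key APIs listed here.

```javascript
// Hypothetical lookup: only the key APIs from the table, not a complete list
const CAPABILITIES_BY_TYPE = {
  sidebar: ['getMeetingContext', 'shareApp'],
  immersive: ['runRenderingContext', 'drawParticipant'],
  camera: ['runRenderingContext'],
  collaborate: ['startCollaborate', 'connect', 'postMessage']
};

// Hypothetical helper: merge the lists for several types, dropping duplicates
function capabilitiesFor(...types) {
  const names = types.flatMap((type) => {
    const list = CAPABILITIES_BY_TYPE[type];
    if (!Array.isArray(list)) throw new Error(`Unknown app type: ${type}`);
    return list;
  });
  return [...new Set(names)];
}

console.log(capabilitiesFor('immersive', 'camera'));
// ['runRenderingContext', 'drawParticipant']
```

The result can be passed as `zoomSdk.config({ capabilities: capabilitiesFor('sidebar') })`.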

## Architecture

```
Frontend (Zoom embedded browser)     Backend (Express/Node.js)
─────────────────────────────────    ────────────────────────
@zoom/appssdk                        OAuth token exchange
zoomSdk.config()                     REST API calls
zoomSdk.getMeetingContext()          Token storage (Redis)
fetch('/api/data')  ─────────────>   Business logic
```
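
A minimal sketch of the backend half of the `fetch('/api/data')` arrow: look up the stored token, call the REST API, and return only what the frontend needs. `createDataHandler`, `tokenStore`, `fetchImpl`, and `req.session.userId` are hypothetical, and the `users/me` call stands in for whatever business logic the app needs.

```javascript
// Hypothetical factory returning an Express-style (req, res) handler.
// tokenStore is any object with get(key), such as a Redis wrapper or a Map.
function createDataHandler({ tokenStore, fetchImpl = fetch }) {
  return async function handleData(req, res) {
    // Assumption: session middleware set userId after the OAuth exchange
    const accessToken = await tokenStore.get(req.session.userId);
    if (!accessToken) {
      return res.status(401).json({ error: 'not_authorized' });
    }

    // The access token stays on the server and is never sent to the frontend
    const zoomRes = await fetchImpl('https://api.zoom.us/v2/users/me', {
      headers: { Authorization: `Bearer ${accessToken}` }
    });
    if (!zoomRes.ok) {
      return res.status(502).json({ error: 'zoom_api_error' });
    }

    const user = await zoomRes.json();
    return res.status(200).json({ id: user.id });
  };
}
```

It would be mounted with `app.get('/api/data', createDataHandler({ tokenStore }))`. Passing the store and `fetch` in as arguments lets the handler be tested without Redis or network access.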

## Quick Start

```javascript
import zoomSdk from '@zoom/appssdk';

await zoomSdk.config({
  capabilities: ['shareApp', 'getMeetingContext', 'getUserContext'],
  version: '0.16'
});

const context = await zoomSdk.getMeetingContext();
console.log('Meeting ID:', context.meetingID);

await zoomSdk.shareApp();
```
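
The same page may also be opened in a regular browser. A minimal sketch of guarding initialization, assuming `config()` rejects when the page is not running inside the Zoom client. `initApp` and the `mode` values are hypothetical.

```javascript
// Hypothetical wrapper: pass in the imported zoomSdk object
async function initApp(sdk, capabilities) {
  try {
    const config = await sdk.config({ capabilities, version: '0.16' });
    return { mode: 'zoom', config };
  } catch (error) {
    // Assumption: a rejection means the Zoom client is unavailable
    console.warn('Zoom SDK unavailable, using preview UI:', error.message);
    return { mode: 'preview', error };
  }
}
```

Call it once at startup, for example `const { mode } = await initApp(zoomSdk, ['shareApp'])`, and skip further SDK calls when `mode` is `'preview'`.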

## Common Tasks

### Building a Poll App

```javascript
import zoomSdk from '@zoom/appssdk';

// Initialize
await zoomSdk.config({
  capabilities: [
    'shareApp',
    'getMeetingContext',
    'getMeetingParticipants',
    'sendAppInvitation'
  ]
});

// Poll state
let currentPoll = {
  question: '',
  options: [],
  votes: {}
};

// Create poll
function createPoll(question, options) {
  currentPoll = {
    question,
    options,
    votes: {}
  };
  broadcastPollState();
}

// Submit vote
async function submitVote(optionIndex) {
  const context = await zoomSdk.getMeetingContext();
  currentPoll.votes[context.participantId] = optionIndex;
  broadcastPollState();
}

// Share results
function getResults() {
  const counts = currentPoll.options.map((_, i) => 
    Object.values(currentPoll.votes).filter(v => v === i).length
  );
  return currentPoll.options.map((opt, i) => ({
    option: opt,
    count: counts[i],
    percentage: (counts[i] / Object.keys(currentPoll.votes).length * 100).toFixed(1)
  }));
}

// Invite others to participate
async function inviteParticipants() {
  await zoomSdk.sendAppInvitation({
    action: 'open',
    message: 'Join the poll!'
  });
}
```
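
If every client broadcasts its whole poll object, two near-simultaneous votes can overwrite each other. One alternative, sketched here, is to send single vote messages and let the backend apply them in arrival order. `applyVote` and the `voterId` field are hypothetical.

```javascript
// Hypothetical server-side reducer: returns a new poll and never mutates the input
function applyVote(poll, { voterId, optionIndex }) {
  const isValid =
    Number.isInteger(optionIndex) &&
    optionIndex >= 0 &&
    optionIndex < poll.options.length;
  if (!isValid) return poll; // Ignore out-of-range votes

  // One entry per voter, so voting again replaces the earlier choice
  return { ...poll, votes: { ...poll.votes, [voterId]: optionIndex } };
}

const messages = [
  { voterId: 'a', optionIndex: 0 },
  { voterId: 'b', optionIndex: 1 },
  { voterId: 'a', optionIndex: 1 }
];
const emptyPoll = { question: 'Ship it?', options: ['Yes', 'No'], votes: {} };
const finalPoll = messages.reduce(applyVote, emptyPoll);

console.log(finalPoll.votes); // { a: 1, b: 1 }
```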

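### Collaborative Whiteboard

Strokes are drawn locally and relayed to other participants. The `/strokes` WebSocket endpoint is a hypothetical backend relay, not part of the SDK.

```javascript
// Whiteboard with real-time sync
const canvas = document.getElementById('whiteboard');
const ctx = canvas.getContext('2d');

// Hypothetical backend endpoint that relays strokes to other participants
const socket = new WebSocket(`wss://${location.host}/strokes`);

function broadcastStroke(stroke) {
  if (socket.readyState === WebSocket.OPEN) {
    socket.send(JSON.stringify(stroke));
  }
}

function onRemoteStroke(handler) {
  socket.addEventListener('message', (event) => handler(JSON.parse(event.data)));
}

// Drawing state (color and width are placeholder defaults)
let isDrawing = false;
let lastX = 0;
let lastY = 0;
let currentColor = '#000000';
let currentWidth = 2;

canvas.addEventListener('mousedown', (e) => {
  isDrawing = true;
  [lastX, lastY] = [e.offsetX, e.offsetY];
});

canvas.addEventListener('mousemove', (e) => {
  if (!isDrawing) return;

  const stroke = {
    from: { x: lastX, y: lastY },
    to: { x: e.offsetX, y: e.offsetY },
    color: currentColor,
    width: currentWidth
  };

  drawStroke(stroke);
  broadcastStroke(stroke);  // Sync with others

  [lastX, lastY] = [e.offsetX, e.offsetY];
});

// Stop drawing when the button is released or the pointer leaves the canvas
canvas.addEventListener('mouseup', () => { isDrawing = false; });
canvas.addEventListener('mouseleave', () => { isDrawing = false; });

function drawStroke(stroke) {
  ctx.beginPath();
  ctx.moveTo(stroke.from.x, stroke.from.y);
  ctx.lineTo(stroke.to.x, stroke.to.y);
  ctx.strokeStyle = stroke.color;
  ctx.lineWidth = stroke.width;
  ctx.lineCap = 'round';
  ctx.stroke();
}

// Receive strokes from others
onRemoteStroke((stroke) => {
  drawStroke(stroke);
});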
```
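
Strokes carry raw pixel coordinates, so they land in different places when participants' canvases differ in size. A minimal sketch of sending coordinates as fractions of the canvas instead, assuming all canvases share the same aspect ratio. `toNormalized` and `fromNormalized` are hypothetical helpers.

```javascript
// Hypothetical helper: pixels -> fractions in [0, 1], applied before sending
function toNormalized(stroke, width, height) {
  const scale = (p) => ({ x: p.x / width, y: p.y / height });
  return { ...stroke, from: scale(stroke.from), to: scale(stroke.to) };
}

// Hypothetical helper: fractions -> local pixels, applied after receiving
function fromNormalized(stroke, width, height) {
  const scale = (p) => ({ x: p.x * width, y: p.y * height });
  return { ...stroke, from: scale(stroke.from), to: scale(stroke.to) };
}

// Drawn on a 400x200 canvas, replayed on an 800x400 canvas
const drawn = { from: { x: 200, y: 100 }, to: { x: 300, y: 50 }, color: '#000', width: 2 };
const replayed = fromNormalized(toNormalized(drawn, 400, 200), 800, 400);

console.log(replayed.from, replayed.to); // { x: 400, y: 200 } { x: 600, y: 100 }
```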

### Meeting Timer/Agenda

```javascript
import zoomSdk from '@zoom/appssdk';

// Timer app
class MeetingTimer {
  constructor() {
    this.agenda = [];
    this.currentItem = 0;
    this.startTime = null;
  }
  
  async init() {
    await zoomSdk.config({
      capabilities: ['getMeetingContext', 'shareApp']
    });
  }
  
  setAgenda(items) {
    // items: [{ title: 'Intro', duration: 5 }, ...]
    this.agenda = items.map(item => ({
      ...item,
      elapsed: 0,
      status: 'pending'
    }));
    this.broadcastState();
  }
  
  start() {
    this.startTime = Date.now();
    this.agenda[this.currentItem].status = 'active';
    this.tick();
  }
  
  tick() {
    const item = this.agenda[this.currentItem];
    const elapsed = Math.floor((Date.now() - this.startTime) / 1000 / 60);
    item.elapsed = elapsed;
    
    if (elapsed >= item.duration) {
      this.alertTimeUp();
    }
    
    this.broadcastState();
    setTimeout(() => this.tick(), 1000);
  }
  
  nextItem() {
    this.agenda[this.currentItem].status = 'completed';
    this.currentItem++;
    if (this.currentItem < this.agenda.length) {
      this.startTime = Date.now();
      this.agenda[this.currentItem].status = 'active';
    }
  }
  
  alertTimeUp() {
    // Visual/audio alert
    document.getElementById('timer').classList.add('warning');
  }
}
```
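
The timer above broadcasts state every second. A lighter option is to send `startTime` once per agenda item and let each client compute the countdown locally. This sketch assumes participant clocks are roughly in sync; `remainingSeconds` and `formatCountdown` are hypothetical helpers.

```javascript
// Hypothetical helper: seconds left on an item, negative once it runs over
function remainingSeconds(startTime, durationMinutes, now = Date.now()) {
  const elapsedSeconds = Math.floor((now - startTime) / 1000);
  return durationMinutes * 60 - elapsedSeconds;
}

// Hypothetical helper: format as m:ss, with a leading minus for overtime
function formatCountdown(seconds) {
  const sign = seconds < 0 ? '-' : '';
  const abs = Math.abs(seconds);
  return `${sign}${Math.floor(abs / 60)}:${String(abs % 60).padStart(2, '0')}`;
}

// A 5-minute item, 90 seconds after it started
console.log(formatCountdown(remainingSeconds(0, 5, 90000))); // 3:30
```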

### Layers API Visuals

```javascript
import zoomSdk from '@zoom/appssdk';

// Layers API for immersive experiences
await zoomSdk.config({
  capabilities: ['runRenderingContext', 'clearRenderingContext']
});

// Start Layers mode
await zoomSdk.runRenderingContext({
  view: 'immersive'
});

// Draw on the video layer
const canvas = document.getElementById('layers-canvas');
const ctx = canvas.getContext('2d');

// Example: Add participant name labels
function drawNameLabel(participant, x, y) {
  ctx.fillStyle = 'rgba(0, 0, 0, 0.7)';
  ctx.fillRect(x, y - 25, 150, 25);
  ctx.fillStyle = 'white';
  ctx.font = '14px Arial';
  ctx.fillText(participant.name, x + 5, y - 8);
}

// Example: Add virtual background effects
function drawVirtualEffect() {
  // Draw confetti, borders, icons, etc.
  // These overlay on top of video
}

// Stop Layers mode
async function exitLayers() {
  await zoomSdk.clearRenderingContext();
}
```
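
Immersive apps also position participant video with `drawParticipant`. A minimal sketch of a near-square grid layout, assuming `drawParticipant` is listed in `capabilities` and accepts `participantUUID`, `x`, `y`, `width`, `height`, and `zIndex` options (verify these against the Layers API reference). `gridLayout` and `drawGrid` are hypothetical helpers.

```javascript
// Hypothetical helper: split the view into equal cells, filled row by row
function gridLayout(count, width, height) {
  if (count === 0) return [];
  const cols = Math.ceil(Math.sqrt(count));
  const rows = Math.ceil(count / cols);
  const cellWidth = Math.floor(width / cols);
  const cellHeight = Math.floor(height / rows);
  return Array.from({ length: count }, (_, i) => ({
    x: (i % cols) * cellWidth,
    y: Math.floor(i / cols) * cellHeight,
    width: cellWidth,
    height: cellHeight
  }));
}

// Hypothetical helper: draw each participant into its cell, one call at a time
async function drawGrid(sdk, participantUUIDs, width, height) {
  const cells = gridLayout(participantUUIDs.length, width, height);
  for (const [i, participantUUID] of participantUUIDs.entries()) {
    // Assumption: option names accepted by drawParticipant
    await sdk.drawParticipant({ participantUUID, ...cells[i], zIndex: 1 });
  }
}

// Third of three participants in a 1280x720 view
console.log(gridLayout(3, 1280, 720)[2]); // { x: 0, y: 360, width: 640, height: 360 }
```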

## Environment Variables

| Variable | Description |
|----------|-------------|
| `ZOOM_APP_CLIENT_ID` | Client ID from the Marketplace App Credentials |
| `ZOOM_APP_CLIENT_SECRET` | Client secret from the Marketplace App Credentials |
| `ZOOM_APP_REDIRECT_URI` | Your server URL followed by `/auth` |
| `SESSION_SECRET` | Random string for cookie signing |
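
A minimal sketch of reading these variables at startup so a missing required value fails immediately instead of during the OAuth flow. The client ID, client secret and redirect URI are required, and `SESSION_SECRET` is recommended; `loadConfig` and the returned property names are hypothetical.

```javascript
// Required variables (SESSION_SECRET is recommended, not required)
const REQUIRED_VARS = [
  'ZOOM_APP_CLIENT_ID',
  'ZOOM_APP_CLIENT_SECRET',
  'ZOOM_APP_REDIRECT_URI'
];

// Hypothetical helper: throws listing every unset or empty required variable
function loadConfig(env = process.env) {
  const missing = REQUIRED_VARS.filter((name) => !env[name]);
  if (missing.length > 0) {
    throw new Error(`Missing environment variables: ${missing.join(', ')}`);
  }
  return {
    clientId: env.ZOOM_APP_CLIENT_ID,
    clientSecret: env.ZOOM_APP_CLIENT_SECRET,
    redirectUri: env.ZOOM_APP_REDIRECT_URI,
    sessionSecret: env.SESSION_SECRET
  };
}
```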

## Detailed Guides

- **[zoom-apps-sdk SKILL.md](../../zoom-apps-sdk/SKILL.md)** - Comprehensive SDK guide
- **[Quick Start](../../zoom-apps-sdk/examples/quick-start.md)** - Hello World app
- **[In-Client OAuth](../../zoom-apps-sdk/examples/in-client-oauth.md)** - Authorization flow
- **[Layers API](../../zoom-apps-sdk/references/layers-api.md)** - Immersive experiences
- **[Immersive Experiences](immersive-experiences.md)** - Custom video layouts
- **[Collaborative Apps](collaborative-apps.md)** - Real-time shared state

## Skill Chain

```
zoom-apps-sdk  -->  oauth  -->  zoom-rest-api (optional)
```
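
The `oauth` step turns an authorization code into the access token that REST calls use. A minimal backend sketch using PKCE with the S256 method from RFC 7636. The token URL, Basic authentication, and S256 support are assumptions to confirm against the In-Client OAuth guide; the function names are hypothetical.

```javascript
const { createHash, randomBytes } = require('node:crypto');

// S256 challenge: base64url(SHA-256(verifier))
function toChallenge(verifier) {
  return createHash('sha256').update(verifier).digest('base64url');
}

// Hypothetical helper: keep the verifier in the server session, send only the challenge
function createPkcePair() {
  const verifier = randomBytes(32).toString('base64url'); // 43 characters
  return { verifier, challenge: toChallenge(verifier) };
}

// Hypothetical helper: build (but do not send) the code-for-token request
function buildTokenRequest({ code, verifier }, env) {
  const credentials = `${env.ZOOM_APP_CLIENT_ID}:${env.ZOOM_APP_CLIENT_SECRET}`;
  return {
    url: 'https://zoom.us/oauth/token', // Assumption: Zoom token endpoint
    options: {
      method: 'POST',
      headers: {
        Authorization: `Basic ${Buffer.from(credentials).toString('base64')}`,
        'Content-Type': 'application/x-www-form-urlencoded'
      },
      body: new URLSearchParams({
        grant_type: 'authorization_code',
        code,
        redirect_uri: env.ZOOM_APP_REDIRECT_URI,
        code_verifier: verifier
      }).toString()
    }
  };
}
```

The backend would then call `fetch(url, options)` and store the returned token server-side.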

## App Publishing Checklist

- [ ] OWASP security headers on all responses
- [ ] HTTPS enforced, valid SSL certificate
- [ ] PKCE OAuth implemented
- [ ] Error handling for all SDK calls
- [ ] Browser preview fallback UI
- [ ] Domain allowlist configured
- [ ] Tested on multiple screen sizes
- [ ] Submit to Zoom Marketplace
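
A minimal sketch of the security-headers item as Express-style middleware. The header values are the ones Zoom's security review requires, and `securityHeaders` is a hypothetical name.

```javascript
// OWASP security headers (required for Marketplace approval)
const SECURITY_HEADERS = {
  'Strict-Transport-Security': 'max-age=31536000',
  'X-Content-Type-Options': 'nosniff',
  'Content-Security-Policy': "frame-ancestors 'self' zoom.us *.zoom.us",
  'Referrer-Policy': 'same-origin'
};

// Hypothetical middleware: sets each header, then passes control on
function securityHeaders(req, res, next) {
  for (const [name, value] of Object.entries(SECURITY_HEADERS)) {
    res.setHeader(name, value);
  }
  next();
}
```

Register it with `app.use(securityHeaders)` before any routes so every response is covered. The content security policy's `frame-ancestors` directive is what allows Zoom's embedded browser to load the app.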

## Resources

- **Zoom Apps docs**: https://developers.zoom.us/docs/zoom-apps/
- **Layers API**: https://developers.zoom.us/docs/zoom-apps/guides/layers-api/
- **Sample apps**: https://github.com/zoom/zoomapps-sample-js
