# Marketplace Publishing & ISV Guide

Build and publish apps on the Zoom App Marketplace for multiple customers.

## Overview

This guide covers building multi-tenant applications for the Zoom Marketplace, handling multiple customer accounts, and the app review process.

## Skills Needed

- **general** - App configuration
- **zoom-rest-api** - Multi-tenant API calls
- **webhooks** - Per-customer event handling

---

## App Types for Marketplace

| App Type | Visibility | Use Case |
|----------|-----------|----------|
| **Account-level (Private)** | Your org only | Internal tools |
| **User-managed (Public)** | Individual users | User-facing apps |
| **Admin-managed (Public)** | Org admins install | Enterprise tools |

For Marketplace publishing, you'll create a **Public** app (either User-managed or Admin-managed).

---

## Multi-Tenant Architecture

### Database Schema

Store per-customer OAuth tokens and settings:

```sql
CREATE TABLE zoom_installations (
    id SERIAL PRIMARY KEY,
    account_id VARCHAR(255) UNIQUE NOT NULL,
    access_token TEXT NOT NULL,
    refresh_token TEXT NOT NULL,
    token_expires_at TIMESTAMP NOT NULL,
    installed_at TIMESTAMP DEFAULT NOW(),
    settings JSONB DEFAULT '{}'
);

CREATE INDEX idx_zoom_account ON zoom_installations(account_id);
```

### OAuth Token Storage

```javascript
/**
 * Store tokens after the OAuth callback.
 *
 * @param {string} code - Authorization code from the redirect.
 * @param {string} state - `state` value from the redirect.
 * @param {?function(string): (boolean|Promise<boolean>)} [verifyState] - Returns
 *   true when `state` matches the value issued for this user's session. Always
 *   pass this in production; without it `state` is not checked.
 * @returns {Promise<string>} The account ID the tokens were stored under.
 * @throws {Error} If `verifyState` rejects the `state` value.
 */
async function handleOAuthCallback(code, state, verifyState = null) {
  // Reject forged callbacks (CSRF) before spending the authorization code
  if (verifyState && !(await verifyState(state))) {
    throw new Error('Invalid OAuth state');
  }
  
  // Exchange code for tokens
  const tokens = await exchangeCodeForTokens(code);
  
  // Get account info
  const accountInfo = await getAccountInfo(tokens.access_token);
  
  // Store or update installation (upsert so a reinstall overwrites old tokens)
  // NOTE(review): tokens are written as-is; consider encrypting them at rest
  await db.query(`
    INSERT INTO zoom_installations 
    (account_id, access_token, refresh_token, token_expires_at)
    VALUES ($1, $2, $3, $4)
    ON CONFLICT (account_id) 
    DO UPDATE SET 
      access_token = $2,
      refresh_token = $3,
      token_expires_at = $4
  `, [
    accountInfo.account_id,
    tokens.access_token,
    tokens.refresh_token,
    new Date(Date.now() + tokens.expires_in * 1000) // seconds -> ms
  ]);
  
  return accountInfo.account_id;
}
```

### Token Refresh

```javascript
async function getValidToken(accountId) {
  const installation = await db.query(
    'SELECT * FROM zoom_installations WHERE account_id = $1',
    [accountId]
  );
  
  if (!installation) {
    throw new Error('Account not installed');
  }
  
  // Check if token needs refresh
  if (new Date(installation.token_expires_at) < new Date()) {
    const newTokens = await refreshTokens(installation.refresh_token);
    
    await db.query(`
      UPDATE zoom_installations 
      SET access_token = $1, refresh_token = $2, token_expires_at = $3
      WHERE account_id = $4
    `, [
      newTokens.access_token,
      newTokens.refresh_token,
      new Date(Date.now() + newTokens.expires_in * 1000),
      accountId
    ]);
    
    return newTokens.access_token;
  }
  
  return installation.access_token;
}
```

---

## Webhook Handling for Multi-Tenant

### Routing by Account

```javascript
// Verify each webhook, answer Zoom's URL validation challenge, and route
// all other events to the customer account they belong to.
app.post('/webhook', async (req, res) => {
  // Verify signature first
  if (!verifyWebhookSignature(req)) {
    return res.status(401).send('Invalid signature');
  }
  
  const { event, payload } = req.body;
  
  // The validation challenge is not tied to an installation, so answer it
  // before the account lookup
  if (event === 'endpoint.url_validation') {
    const { createHmac } = require('crypto');
    const encryptedToken = createHmac('sha256', process.env.ZOOM_WEBHOOK_SECRET)
      .update(payload.plainToken)
      .digest('hex');
    return res.status(200).json({ plainToken: payload.plainToken, encryptedToken });
  }
  
  const accountId = payload.account_id;
  
  try {
    // Check if this account has installed our app
    const installation = await getInstallation(accountId);
    if (!installation) {
      console.log(`Webhook for unknown account: ${accountId}`);
      return res.status(200).send(); // Still return 200
    }
    
    // Process event for this customer
    await processEventForCustomer(accountId, event, payload);
    
    return res.status(200).send();
  } catch (err) {
    // Always send a response; a rejected async handler could otherwise leave the request open
    console.error(`Failed to process ${event} for account ${accountId}`, err);
    return res.status(500).send();
  }
});

/**
 * Forward a webhook event to its handler; unrecognized events are ignored.
 *
 * @param {string} accountId - Account the event belongs to.
 * @param {string} event - Webhook event name.
 * @param {object} payload - Webhook payload, passed to the handler unchanged.
 * @returns {Promise<void>}
 */
async function processEventForCustomer(accountId, event, payload) {
  if (event === 'meeting.started') {
    await handleMeetingStarted(accountId, payload);
    return;
  }
  
  if (event === 'recording.completed') {
    await handleRecordingCompleted(accountId, payload);
  }
}
```

### Deauthorization Handling

When a customer uninstalls your app, handle the `app_deauthorized` event and clean up their data:

```javascript
// Remove a customer's installation and data when they uninstall the app.
// NOTE: if another handler is already registered on this path and sends a
// response, this one never runs - merge this branch into that handler instead.
app.post('/webhook', async (req, res) => {
  // This handler deletes data, so never act on an unverified request
  if (!verifyWebhookSignature(req)) {
    return res.status(401).send('Invalid signature');
  }
  
  const { event, payload } = req.body;
  
  if (event === 'app_deauthorized') {
    const accountId = payload.account_id;
    
    try {
      // Clean up customer data
      await db.query('DELETE FROM zoom_installations WHERE account_id = $1', [accountId]);
      
      // Optional: Delete customer data per compliance requirements
      await cleanupCustomerData(accountId);
    } catch (err) {
      // Report the failure instead of leaving the request without a response
      console.error(`Deauthorization cleanup failed for account: ${accountId}`, err);
      return res.status(500).send();
    }
    
    console.log(`App deauthorized for account: ${accountId}`);
  }
  
  return res.status(200).send();
});
```

---

## API Calls for Specific Customers

```javascript
/** Zoom REST API client bound to a single customer account. */
class ZoomAPIClient {
  /** @param {string} accountId - Account whose stored token is used for requests. */
  constructor(accountId) {
    this.accountId = accountId;
  }
  
  /**
   * Send an authenticated request to the Zoom v2 API.
   *
   * @param {string} method - HTTP method.
   * @param {string} endpoint - Path appended to the API base URL.
   * @param {?object} [data=null] - Request body.
   * @returns {Promise<*>} The response body.
   */
  async request(method, endpoint, data = null) {
    // Fetched on every call so an expired token gets refreshed
    const token = await getValidToken(this.accountId);
    
    const response = await axios({
      method,
      url: `https://api.zoom.us/v2${endpoint}`,
      headers: {
        'Authorization': `Bearer ${token}`,
        'Content-Type': 'application/json'
      },
      data
    });
    
    return response.data;
  }
  
  /**
   * Create a meeting for a user.
   *
   * @param {string} userId - User identifier, e.g. 'me'.
   * @param {object} meetingData - Meeting fields sent as the request body.
   * @returns {Promise<*>} The response body.
   */
  async createMeeting(userId, meetingData) {
    // Encode so characters such as '/' or '?' cannot alter the request path
    return this.request('POST', `/users/${encodeURIComponent(userId)}/meetings`, meetingData);
  }
  
  /**
   * List users (one request per call).
   *
   * @param {object} [params={}] - Query parameters, e.g. { page_size, next_page_token }.
   * @returns {Promise<*>} The response body.
   */
  async getUsers(params = {}) {
    const query = new URLSearchParams(params).toString();
    return this.request('GET', query ? `/users?${query}` : '/users');
  }
}

// Usage: create a meeting on behalf of one customer account
const customerAccountId = 'customer_account_id';
const meetingDetails = { topic: 'Team Sync' };

const client = new ZoomAPIClient(customerAccountId);
const meeting = await client.createMeeting('me', meetingDetails);
```

---

## Scopes for Marketplace Apps

Request only the minimum scopes your app needs:

```javascript
// Good - specific scopes
const scopes = [
  'meeting:read',
  'meeting:write',
  'user:read'
];

// Bad - overly broad (shown for contrast only; do not request these)
const overlyBroadScopes = [
  'account:read:admin',
  'account:write:admin'
];
```

### Scope Descriptions

Provide clear descriptions for each scope in Marketplace:

| Scope | User-Facing Description |
|-------|------------------------|
| `meeting:read` | View your meetings |
| `meeting:write` | Create and update meetings on your behalf |
| `recording:read` | Access your meeting recordings |

---

## App Review Process

### Pre-Submission Checklist

- [ ] All required scopes have descriptions
- [ ] Privacy policy URL is valid and accessible
- [ ] Terms of service URL is valid
- [ ] Support email/URL is configured
- [ ] App description is clear and accurate
- [ ] Screenshots show actual app functionality
- [ ] Deauthorization webhook handles cleanup
- [ ] OAuth flow completes successfully
- [ ] Error handling is user-friendly

### Common Rejection Reasons

1. **Excessive scopes** - Only request what you need
2. **Missing deauthorization handling** - Must handle `app_deauthorized`
3. **Broken OAuth flow** - Test thoroughly
4. **Poor error messages** - Be user-friendly
5. **Privacy policy issues** - Must cover Zoom data usage
6. **Non-functional features** - All advertised features must work

### Testing Before Submission

```javascript
// Walk through the OAuth flow, an API call, and a webhook before submitting
async function testOAuthFlow() {
  // Step 1: print the authorization URL
  console.log('Auth URL:', generateAuthUrl());
  
  // Steps 2-3 are manual: finish OAuth in a browser, then check the stored tokens
  
  // Step 4: exercise the API with the test account
  const userList = await new ZoomAPIClient(testAccountId).getUsers();
  console.log('Users:', userList);
  
  // Step 5: exercise webhook handling
  const eventName = 'meeting.started';
  await simulateWebhook(eventName, testPayload);
}

// Test deauthorization; throws if the installation was not removed
async function testDeauthorization() {
  // Simulate deauth webhook
  await simulateWebhook('app_deauthorized', {
    account_id: testAccountId
  });
  
  // Verify cleanup. console.assert only logs, so throw to make the test fail.
  // A falsy check accepts both null and undefined as "not installed".
  const installation = await getInstallation(testAccountId);
  if (installation) {
    throw new Error('Installation should be deleted');
  }
}
```

---

## Data Residency & Compliance

### Handle Regional Requirements

```javascript
/**
 * Determine the storage region from the account's data residency setting.
 *
 * @param {string} accountId - Customer account ID.
 * @param {string} [fallbackRegion='us-east-1'] - Used when the region is not mapped.
 * @returns {Promise<string>} Storage region name.
 */
async function getStorageRegion(accountId, fallbackRegion = 'us-east-1') {
  const accountInfo = await zoomClient.getAccountInfo(accountId);
  
  // Map Zoom data center to storage region.
  // A Map avoids matching inherited object keys such as 'constructor'.
  const regionMap = new Map([
    ['US', 'us-east-1'],
    ['EU', 'eu-west-1'],
    ['AU', 'ap-southeast-2'],
    ['IN', 'ap-south-1']
  ]);
  
  return regionMap.get(accountInfo.data_residency_region) ?? fallbackRegion;
}

// Write `data` through the storage client for the account's region
async function storeData(accountId, data) {
  const storage = getStorageClient(await getStorageRegion(accountId));
  await storage.put(data);
}
```

---

## Rate Limiting for Multi-Tenant

Implement per-customer rate limiting:

```javascript
const rateLimit = require('express-rate-limit');
const RedisStore = require('rate-limit-redis');

const apiLimiter = rateLimit({
  store: new RedisStore({
    client: redisClient,
    prefix: 'rl:'
  }),
  windowMs: 60 * 1000, // 1 minute
  max: 100, // 100 requests per minute per customer
  keyGenerator: (req) => {
    // Rate limit per customer account
    return req.headers['x-account-id'] || req.ip;
  }
});

app.use('/api/', apiLimiter);
```

---

## Publishing Steps

1. **Development** - Build and test thoroughly
2. **Submit for Review** - In Marketplace portal
3. **Review Period** - Typically 2-4 weeks
4. **Address Feedback** - Fix any issues found
5. **Approval** - App goes live
6. **Maintenance** - Monitor, update, support

## Resources

- **Marketplace Portal**: https://marketplace.zoom.us/
- **Publishing Guide**: https://developers.zoom.us/docs/zoom-apps/publishing/
- **App Review**: https://developers.zoom.us/docs/distribute/app-review/
- **ISV Program**: https://zoom.us/partners/isv
