# Meeting Automation

Schedule, update, and delete Zoom meetings programmatically.

## Overview

Use the Zoom REST API to automate meeting management - create meetings, update settings, manage participants, and delete meetings without manual intervention.

If your primary goal is deterministic backend automation, stay on REST API.
If your primary goal is AI-agent tool invocation (for example, natural-language meeting management), route to `zoom-mcp` instead.

## Skills Needed

- **zoom-rest-api** - Primary
- **zoom-mcp** - Optional alternative for AI-driven tool workflows

## Prerequisites

- Server-to-Server OAuth or OAuth app (the examples below assume a valid access token from this app is available as `accessToken`)
- `meeting:write` scope

## Quick Start

```bash
# Create a 60-minute meeting via POST /users/me/meetings.
# Replace {accessToken} with your OAuth access token before running.
endpoint="https://api.zoom.us/v2/users/me/meetings"
payload='{
    "topic": "Automated Meeting",
    "type": 2,
    "start_time": "2024-01-15T10:00:00Z",
    "duration": 60
  }'

curl --request POST "$endpoint" \
  --header "Authorization: Bearer {accessToken}" \
  --header "Content-Type: application/json" \
  --data "$payload"
```

## Common Tasks

### Creating Recurring Meetings

```javascript
const axios = require('axios');

// Daily recurring meeting
async function createDailyMeeting() {
  const response = await axios.post(
    'https://api.zoom.us/v2/users/me/meetings',
    {
      topic: 'Daily Standup',
      type: 8,  // Recurring with fixed time
      start_time: '2024-01-15T09:00:00Z',
      duration: 15,
      timezone: 'America/Los_Angeles',
      recurrence: {
        type: 1,  // Daily
        repeat_interval: 1,  // Every day
        end_times: 90  // 90 occurrences
      },
      settings: {
        join_before_host: true,
        waiting_room: false,
        mute_upon_entry: true
      }
    },
    {
      headers: {
        'Authorization': `Bearer ${accessToken}`,
        'Content-Type': 'application/json'
      }
    }
  );
  
  return response.data;
}

/**
 * Create a 60-minute team sync that repeats every Monday and Wednesday.
 * @returns {Promise<object>} The response body returned by the Zoom API.
 */
async function createWeeklyMeeting() {
  const recurrence = {
    type: 2,  // Weekly
    repeat_interval: 1,
    weekly_days: '2,4',  // 1=Sun, 2=Mon, ... so 2,4 = Monday, Wednesday
    end_date_time: '2024-12-31T00:00:00Z'
  };
  const meeting = {
    topic: 'Weekly Team Sync',
    type: 8,  // Recurring with fixed time
    start_time: '2024-01-15T14:00:00Z',
    duration: 60,
    recurrence
  };
  const headers = { 'Authorization': `Bearer ${accessToken}` };

  const { data } = await axios.post('https://api.zoom.us/v2/users/me/meetings', meeting, { headers });
  return data;
}
```

### Updating Meeting Settings

```javascript
// Update meeting details
async function updateMeeting(meetingId, updates) {
  await axios.patch(
    `https://api.zoom.us/v2/meetings/${meetingId}`,
    {
      topic: updates.topic,
      start_time: updates.startTime,
      duration: updates.duration,
      settings: {
        host_video: updates.hostVideo ?? true,
        participant_video: updates.participantVideo ?? false,
        join_before_host: updates.joinBeforeHost ?? false,
        waiting_room: updates.waitingRoom ?? true,
        mute_upon_entry: updates.muteOnEntry ?? true,
        auto_recording: updates.autoRecording ?? 'none'  // 'local', 'cloud', 'none'
      }
    },
    { headers: { 'Authorization': `Bearer ${accessToken}` }}
  );
}

// Add meeting co-hosts
async function addCoHosts(meetingId, emails) {
  // Co-hosts must be set before meeting starts
  await axios.patch(
    `https://api.zoom.us/v2/meetings/${meetingId}`,
    {
      settings: {
        alternative_hosts: emails.join(';'),
        alternative_hosts_email_notification: true
      }
    },
    { headers: { 'Authorization': `Bearer ${accessToken}` }}
  );
}
```

### Managing Registrants

```javascript
/**
 * Register a person for a meeting, sending company and role as custom questions.
 * @param {string|number} meetingId - ID of the meeting.
 * @param {object} registrant - { email, firstName, lastName, company, role }.
 * @returns {Promise<object>} Response body, including the registrant's join_url.
 */
async function addRegistrant(meetingId, registrant) {
  const { email, firstName, lastName, company, role } = registrant;
  const url = `https://api.zoom.us/v2/meetings/${meetingId}/registrants`;
  const payload = {
    email,
    first_name: firstName,
    last_name: lastName,
    custom_questions: [
      { title: 'Company', value: company },
      { title: 'Role', value: role }
    ]
  };
  const headers = { 'Authorization': `Bearer ${accessToken}` };

  const { data } = await axios.post(url, payload, { headers });
  return data;
}

// List registrants
async function listRegistrants(meetingId, status = 'approved') {
  // status: 'pending', 'approved', 'denied'
  const response = await axios.get(
    `https://api.zoom.us/v2/meetings/${meetingId}/registrants?status=${status}`,
    { headers: { 'Authorization': `Bearer ${accessToken}` }}
  );
  
  return response.data.registrants;
}

/**
 * Approve, deny, or cancel a single registrant.
 * @param {string|number} meetingId - ID of the meeting.
 * @param {string} registrantId - ID of the registrant to update.
 * @param {string} action - 'approve', 'deny', or 'cancel'.
 * @returns {Promise<void>}
 */
async function updateRegistrantStatus(meetingId, registrantId, action) {
  const url = `https://api.zoom.us/v2/meetings/${meetingId}/registrants/status`;
  const registrants = [{ id: registrantId }];
  const headers = { 'Authorization': `Bearer ${accessToken}` };

  await axios.put(url, { action, registrants }, { headers });
}
```

### Deleting/Canceling Meetings

```javascript
/**
 * Delete a meeting.
 * @param {string|number} meetingId - ID of the meeting to delete.
 * @param {boolean} [notifyHosts=true] - Sent as the schedule_for_reminder query parameter.
 * @returns {Promise<void>}
 */
async function deleteMeeting(meetingId, notifyHosts = true) {
  const url = `https://api.zoom.us/v2/meetings/${meetingId}?schedule_for_reminder=${notifyHosts}`;
  const headers = { 'Authorization': `Bearer ${accessToken}` };

  await axios.delete(url, { headers });
}

/**
 * Delete one occurrence of a recurring meeting.
 * @param {string|number} meetingId - ID of the recurring meeting.
 * @param {string|number} occurrenceId - Sent as the occurrence_id query parameter.
 * @returns {Promise<void>}
 */
async function deleteOccurrence(meetingId, occurrenceId) {
  const url = `https://api.zoom.us/v2/meetings/${meetingId}?occurrence_id=${occurrenceId}`;
  const headers = { 'Authorization': `Bearer ${accessToken}` };

  await axios.delete(url, { headers });
}

/**
 * End a live meeting by sending the 'end' action to its status endpoint.
 * @param {string|number} meetingId - ID of the meeting to end.
 * @returns {Promise<void>}
 */
async function endMeeting(meetingId) {
  const url = `https://api.zoom.us/v2/meetings/${meetingId}/status`;
  const payload = { action: 'end' };
  const headers = { 'Authorization': `Bearer ${accessToken}` };

  await axios.put(url, payload, { headers });
}
```

### Rate Limit Considerations

| Operation | Limit |
|-----------|-------|
| Create/Update meetings | 100 per user per day |
| API calls (Light) | 30/sec (Pro), 80/sec (Business+) |
| API calls (Heavy) | 10/sec (Pro), 40/sec (Business+) |

```javascript
// Implement rate limiting
const Bottleneck = require('bottleneck');

const limiter = new Bottleneck({
  minTime: 100,  // At least 100 ms between calls = 10 requests per second max
  maxConcurrent: 5
});

/**
 * Create a meeting from the given request body.
 * @param {object} meeting - Create-meeting payload (topic, type, start_time, ...).
 * @returns {Promise<object>} The response body returned by the Zoom API.
 */
async function createMeeting(meeting) {
  const response = await axios.post(
    'https://api.zoom.us/v2/users/me/meetings',
    meeting,
    { headers: { 'Authorization': `Bearer ${accessToken}` }}
  );

  return response.data;
}

// Takes the same arguments as createMeeting, but calls are scheduled through the limiter
const createMeetingLimited = limiter.wrap(createMeeting);
```

## Resources

- **API Reference**: https://developers.zoom.us/docs/api/rest/reference/zoom-api/methods/#tag/Meetings
- **Rate Limits**: https://developers.zoom.us/docs/api/rest/rate-limits/
