# Meeting Bots

Build bots that join Zoom meetings for AI processing, transcription, and automation.

## Overview

Meeting bots are headless applications that join Zoom meetings as participants to perform tasks like recording, transcription, real-time AI processing, or automated interactions.

## Skills Needed

- **meeting-sdk/linux** - Visible bot join flow, raw recording, and raw media access
- **zoom-rest-api** - Meeting lookup, OBF (On Behalf Of) and ZAK (Zoom Access Key) token retrieval, and optional cloud-recording settings
- **zoom-webhooks** - Optional if you want Zoom-managed cloud recording download after the meeting
- **zoom-rtms** - Alternative when you need invisible media access instead of a visible participant bot

## Architecture

```
Meeting Bot Architecture:
┌─────────────────┐     ┌─────────────────┐
│   Zoom Meeting  │────▶│  Bot (Linux)    │
│                 │     │  - Meeting SDK  │
│                 │◀────│  - Raw audio    │
└─────────────────┘     │  - Raw video    │
                        └────────┬────────┘
                                 │
                        ┌────────▼────────┐
                        │  AI Pipeline    │
                        │  - Transcription│
                        │  - Analysis     │
                        └─────────────────┘
```
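The arrow from the bot to the AI pipeline is often a queue, so that slow processing does not stall SDK callbacks. A minimal sketch, assuming that dropping the oldest frame is acceptable under load. `MediaQueue` is a hypothetical helper, not part of the Meeting SDK.

```cpp
#include <cstddef>
#include <deque>
#include <mutex>
#include <utility>
#include <vector>

// Hypothetical hand-off between SDK callbacks and the AI pipeline.
class MediaQueue {
public:
    explicit MediaQueue(std::size_t capacity) : capacity_(capacity) {}

    // Producer side: copies the buffer.
    void push(const char* data, std::size_t len) {
        std::vector<char> frame(data, data + len);
        std::lock_guard<std::mutex> lock(mutex_);
        if (!frames_.empty() && frames_.size() >= capacity_) {
            frames_.pop_front();  // Drop the oldest frame instead of waiting
            ++dropped_;
        }
        frames_.push_back(std::move(frame));
    }

    // Consumer side: returns false when nothing is queued.
    bool tryPop(std::vector<char>& out) {
        std::lock_guard<std::mutex> lock(mutex_);
        if (frames_.empty()) return false;
        out = std::move(frames_.front());
        frames_.pop_front();
        return true;
    }

    std::size_t dropped() const {
        std::lock_guard<std::mutex> lock(mutex_);
        return dropped_;
    }

private:
    const std::size_t capacity_;
    std::size_t dropped_ = 0;
    std::deque<std::vector<char>> frames_;
    mutable std::mutex mutex_;
};
```

Dropping frames suits live analysis. A bot that must keep every sample would write to disk instead.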

## Platform

| Platform | Recommended |
|----------|-------------|
| Linux | Yes - headless, server-side |
| Windows | Possible but not typical |
| macOS | Possible but not typical |

## Key Features

- Join meetings programmatically
- Access raw audio/video data
- Start and stop raw recording explicitly
- Real-time transcription
- AI processing (sentiment, summarization)

## Automatic Join + Recording Pattern

Use this chain when the user asks for a bot that automatically joins and records a meeting:

```text
zoom-rest-api
  -> fetch meeting metadata
  -> mint OBF/ZAK token
meeting-sdk/linux
  -> join as visible participant
  -> StartRawRecording()
  -> subscribe audio/video delegates
  -> write PCM/YUV or send to downstream pipeline
optional zoom-webhooks + zoom-rest-api
  -> receive recording.completed
  -> download Zoom-managed cloud recording assets
```
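Each step in this chain depends on the previous one, and several complete through asynchronous callbacks, so one option is to track progress as a small state machine. A minimal sketch covering the REST and Meeting SDK steps; `BotState` and `nextState` are hypothetical names, and treating any failure as terminal is an assumption.

```cpp
// Hypothetical lifecycle states mirroring the join-and-record chain.
enum class BotState {
    FetchingMetadata,
    MintingToken,
    Joining,
    StartingRecording,
    Subscribing,
    Streaming,
    Failed
};

// Returns the state to enter once the current step has finished.
// Assumption: any failed step is terminal; retries are handled elsewhere.
BotState nextState(BotState current, bool stepSucceeded) {
    if (!stepSucceeded) return BotState::Failed;
    switch (current) {
        case BotState::FetchingMetadata:  return BotState::MintingToken;
        case BotState::MintingToken:      return BotState::Joining;
        case BotState::Joining:           return BotState::StartingRecording;
        case BotState::StartingRecording: return BotState::Subscribing;
        case BotState::Subscribing:       return BotState::Streaming;
        case BotState::Streaming:         return BotState::Streaming;
        case BotState::Failed:            return BotState::Failed;
    }
    return BotState::Failed;
}
```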

### Raw Recording Control

```cpp
void onMeetingStatusChanged(MeetingStatus status, int iResult) {
    if (status != MEETING_STATUS_INMEETING) return;

    auto* recordCtrl = m_meetingService->GetMeetingRecordingController();
    if (!recordCtrl) {
        throw std::runtime_error("recording_controller_unavailable");
    }

    if (recordCtrl->CanStartRawRecording() != SDKERR_SUCCESS) {
        throw std::runtime_error("raw_recording_not_permitted");
    }

    SDKError err = recordCtrl->StartRawRecording();
    if (err != SDKERR_SUCCESS) {
        throw std::runtime_error("start_raw_recording_failed");
    }

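    // Delegates must outlive their subscriptions; free them after unsubscribing
    err = GetAudioRawdataHelper()->subscribe(new AudioRawDataDelegate(), true);
    if (err != SDKERR_SUCCESS) {
        throw std::runtime_error("audio_subscribe_failed");
    }

    IZoomSDKRenderer* renderer = nullptr;
    err = createRenderer(&renderer, new VideoRawDataDelegate());
    if (err != SDKERR_SUCCESS || !renderer) {
        throw std::runtime_error("create_renderer_failed");
    }
    renderer->setRawDataResolution(ZoomSDKResolution_720P);
    // activeSpeakerUserId is tracked by your own code
    renderer->subscribe(activeSpeakerUserId, RAW_DATA_TYPE_VIDEO);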
}
```

### Choose the Right Recording Output

| Requirement | Correct path |
|-------------|--------------|
| Bot-owned audio/video files or real-time AI processing | Meeting SDK Linux raw recording |
| Zoom-hosted MP4/M4A/transcript files after meeting end | Cloud recording settings + webhooks + recordings REST API |

`StartRawRecording()` enables raw media flow. It does not create a finished MP4 by itself. You still need to persist PCM/YUV or post-process it with your own pipeline.
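One simple way to make captured PCM playable is to prefix it with a 44-byte WAV header. A minimal sketch, assuming 16-bit little-endian samples; `makeWavHeader` and `putLE` are hypothetical helpers, and the sample rate should come from `GetSampleRate()` rather than a constant.

```cpp
#include <cstdint>
#include <string>

// Appends the low `bytes` bytes of `value` in little-endian order.
static void putLE(std::string& out, std::uint32_t value, int bytes) {
    for (int i = 0; i < bytes; ++i) {
        out.push_back(static_cast<char>((value >> (8 * i)) & 0xFF));
    }
}

// Hypothetical helper: builds a canonical WAV header.
// Assumption: samples are 16-bit little-endian PCM.
std::string makeWavHeader(std::uint32_t dataBytes, std::uint32_t sampleRate,
                          std::uint16_t channels) {
    const std::uint32_t bitsPerSample = 16;
    const std::uint32_t blockAlign = channels * bitsPerSample / 8;

    std::string h;
    h += "RIFF";
    putLE(h, 36 + dataBytes, 4);           // File size minus the first 8 bytes
    h += "WAVE";
    h += "fmt ";
    putLE(h, 16, 4);                       // Size of the fmt chunk
    putLE(h, 1, 2);                        // Format tag 1 = uncompressed PCM
    putLE(h, channels, 2);
    putLE(h, sampleRate, 4);
    putLE(h, sampleRate * blockAlign, 4);  // Bytes per second
    putLE(h, blockAlign, 2);
    putLE(h, bitsPerSample, 2);
    h += "data";
    putLE(h, dataBytes, 4);
    return h;
}
```

The header stores the data length, so write a placeholder first and rewrite it once the meeting ends and the byte count is known.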

## Bot Implementation Patterns

### 1. Bot Authentication Flow

```cpp
// Step 1: Generate JWT for SDK authentication
void generateJWT(const string& key, const string& secret) {
    auto iat = chrono::system_clock::now();
    auto exp = iat + chrono::hours{24};
    
    m_jwt = jwt::create()
        .set_type("JWT")
        .set_issued_at(iat)
        .set_expires_at(exp)
        .set_payload_claim("appKey", claim(key))
        .set_payload_claim("tokenExp", claim(exp))
        .sign(algorithm::hs256{secret});
}

// Step 2: Authenticate SDK
AuthContext ctx;
ctx.jwt_token = m_jwt;
m_authService->SDKAuth(ctx);
// Wait for onAuthenticationReturn callback
```
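To see what gets signed, the claims set above correspond to a small JSON payload with timestamps in Unix seconds. A minimal sketch of that payload plus a refresh check for long-running bots; `buildJwtPayload`, `jwtNeedsRefresh`, and the 10-minute margin are assumptions, and a JWT library may order the keys differently.

```cpp
#include <cstdint>
#include <string>

constexpr std::int64_t kTokenLifetimeSec = 24 * 60 * 60;  // 24 hours

// Hypothetical helper: shows the unsigned payload only.
// Assumption: appKey contains no characters that need JSON escaping.
std::string buildJwtPayload(const std::string& appKey, std::int64_t iat) {
    const std::string expiry = std::to_string(iat + kTokenLifetimeSec);
    return "{\"appKey\":\"" + appKey + "\",\"iat\":" + std::to_string(iat) +
           ",\"exp\":" + expiry + ",\"tokenExp\":" + expiry + "}";
}

// Hypothetical helper: true once the token is within marginSec of expiring.
bool jwtNeedsRefresh(std::int64_t now, std::int64_t expiry,
                     std::int64_t marginSec = 600) {
    return now + marginSec >= expiry;
}
```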

### 2. Joining a Meeting as a Bot

```cpp
JoinParam joinParam;
joinParam.userType = SDK_UT_WITHOUT_LOGIN;
JoinParam4WithoutLogin& param = joinParam.param.withoutloginuserJoin;
param.meetingNumber = meetingNumber;
param.userName = "My Transcription Bot";  // Display name
param.psw = password;
param.isVideoOff = true;   // Bots typically don't need video
param.isAudioOff = false;  // Need audio for transcription

// For own meetings: Use ZAK token
param.userZAK = zakToken;

// For external meetings (after Feb 2026): Use OBF token
param.onBehalfToken = obfToken;

err = m_meetingService->Join(joinParam);
```

**Token Requirements:**

| Meeting Type | Required Tokens |
|--------------|-----------------|
| Your own meetings | JWT + ZAK |
| External meetings (before Feb 2026) | JWT only |
| External meetings (after Feb 2026) | JWT + OBF |
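The table reduces to one decision made before the join: which token, if any, accompanies the JWT. A minimal sketch; `JoinToken`, `requiredJoinToken`, and the `obfEnforced` flag are hypothetical, and reading that flag from configuration rather than the system date is an assumption.

```cpp
// Hypothetical enum: the token needed in addition to the SDK JWT.
enum class JoinToken { None, Zak, Obf };

// obfEnforced is an assumed config flag that is true once the
// Feb 2026 requirement applies to external meetings.
JoinToken requiredJoinToken(bool isOwnMeeting, bool obfEnforced) {
    if (isOwnMeeting) return JoinToken::Zak;                // JWT + ZAK
    return obfEnforced ? JoinToken::Obf : JoinToken::None;  // JWT + OBF, or JWT only
}
```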

### 3. Capturing Audio Streams

```cpp
class AudioRawDataDelegate : public IZoomSDKAudioRawDataDelegate {
public:
    void onMixedAudioRawDataReceived(AudioRawData *data) override {
        // Mixed audio from all participants
        // Format: 16-bit PCM, 16kHz or 32kHz, mono
        
        // Send to transcription service
        transcriptionService.process(
            data->GetBuffer(), 
            data->GetBufferLen(),
            data->GetSampleRate()
        );
    }
    
    void onOneWayAudioRawDataReceived(AudioRawData* data, uint32_t node_id) override {
        // Individual participant audio - useful for speaker identification
        speakerIdentifier.process(node_id, data);
    }
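
    // Also override the interface's remaining pure virtual callbacks
};

// Subscribe after joining the meeting and calling StartRawRecording()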
auto* pRawDataHelper = GetAudioRawdataHelper();
pRawDataHelper->subscribe(new AudioRawDataDelegate());
```
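Callback buffer sizes may not match what a transcription service expects, so it can help to regroup audio into fixed-duration chunks. A minimal sketch, assuming 16-bit mono PCM as noted in the callback; `PcmChunker` is a hypothetical helper and the chunk length is up to you.

```cpp
#include <cstddef>
#include <vector>

// Hypothetical helper: regroups PCM into fixed-duration chunks.
// Assumption: 16-bit mono audio, so 2 bytes per sample.
class PcmChunker {
public:
    PcmChunker(unsigned sampleRate, unsigned chunkMs)
        : chunkBytes_(static_cast<std::size_t>(sampleRate) * chunkMs / 1000 * 2) {}

    // Buffers the input and returns every complete chunk now available.
    std::vector<std::vector<char>> feed(const char* data, std::size_t len) {
        pending_.insert(pending_.end(), data, data + len);

        std::vector<std::vector<char>> chunks;
        std::size_t offset = 0;
        while (chunkBytes_ > 0 && pending_.size() - offset >= chunkBytes_) {
            chunks.emplace_back(pending_.begin() + offset,
                                pending_.begin() + offset + chunkBytes_);
            offset += chunkBytes_;
        }
        pending_.erase(pending_.begin(), pending_.begin() + offset);  // Keep the remainder
        return chunks;
    }

    std::size_t pendingBytes() const { return pending_.size(); }

private:
    const std::size_t chunkBytes_;
    std::vector<char> pending_;
};
```

At 32 kHz, a 100 ms chunk holds 3,200 samples, or 6,400 bytes.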

### 4. Processing Video Frames

```cpp
class VideoRawDataDelegate : public IZoomSDKRendererDelegate {
public:
    void onRawDataFrameReceived(YUVRawDataI420 *data) override {
        // Format: I420 (YUV 4:2:0) - contiguous planar data
        int width = data->GetStreamWidth();
        int height = data->GetStreamHeight();
        
        // Option 1: Save raw YUV for later processing
        yuvFile.write(data->GetYBuffer(), width * height);
        yuvFile.write(data->GetUBuffer(), (width/2) * (height/2));
        yuvFile.write(data->GetVBuffer(), (width/2) * (height/2));
        
        // Option 2: Convert to OpenCV for real-time processing
        // (requires copying planes into contiguous buffer first)
    }
};

// Subscribe to specific user's video
auto* pVideoHelper = GetRawdataRendererHelper();
pVideoHelper->setRawDataResolution(ZoomSDKResolution_720P);
pVideoHelper->subscribe(userId, RAW_DATA_TYPE_VIDEO, new VideoRawDataDelegate());
```
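Option 2 needs the three planes in a single buffer. A minimal sketch, assuming even dimensions and planes without row padding (the same assumption the file writes above make); `packI420` is a hypothetical helper.

```cpp
#include <cstddef>
#include <vector>

// Hypothetical helper: copies Y, U, and V planes into one contiguous I420 buffer.
// Assumptions: even width and height, no padding at the end of rows.
std::vector<char> packI420(const char* y, const char* u, const char* v,
                           std::size_t width, std::size_t height) {
    const std::size_t lumaSize = width * height;
    const std::size_t chromaSize = (width / 2) * (height / 2);  // Quarter resolution

    std::vector<char> frame;
    frame.reserve(lumaSize + 2 * chromaSize);
    frame.insert(frame.end(), y, y + lumaSize);
    frame.insert(frame.end(), u, u + chromaSize);
    frame.insert(frame.end(), v, v + chromaSize);
    return frame;
}
```

The result is 1.5 bytes per pixel (1,382,400 bytes at 1280x720). OpenCV can wrap it as a single-channel `cv::Mat` with `height * 3 / 2` rows and convert it with `cv::cvtColor` using `cv::COLOR_YUV2BGR_I420`.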

### 5. Handling Participant Events

```cpp
class MeetingParticipantsDelegate : public IMeetingParticipantsCtrlEvent {
public:
    void onUserJoin(IList<unsigned int>* lstUserID, const wchar_t* strUserList) override {
        // New participants joined
        for (int i = 0; i < lstUserID->GetCount(); i++) {
            unsigned int userId = lstUserID->GetItem(i);
            auto userInfo = m_participantsCtrl->GetUserByUserID(userId);
            log("User joined: " + userInfo->GetUserName());
            
            // Subscribe to their video if needed
            subscribeToUserVideo(userId);
        }
    }
    
    void onUserLeft(IList<unsigned int>* lstUserID, const wchar_t* strUserList) override {
        // Participants left
    }
    
    void onHostChangeNotification(unsigned int userId) override {
        // Host changed
    }
};
```
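These events are a convenient place to maintain an ID-to-name map for labeling transcripts. A minimal sketch; `Roster` is a hypothetical helper.

```cpp
#include <mutex>
#include <string>
#include <unordered_map>

// Hypothetical helper: resolves user IDs to speaker labels.
class Roster {
public:
    void onJoin(unsigned int userId, const std::string& name) {
        std::lock_guard<std::mutex> lock(mutex_);
        Entry& entry = entries_[userId];
        entry.name = name;
        entry.present = true;
    }

    // Keeps the name so late transcription results can still be labeled.
    void onLeft(unsigned int userId) {
        std::lock_guard<std::mutex> lock(mutex_);
        auto it = entries_.find(userId);
        if (it != entries_.end()) it->second.present = false;
    }

    bool isPresent(unsigned int userId) const {
        std::lock_guard<std::mutex> lock(mutex_);
        auto it = entries_.find(userId);
        return it != entries_.end() && it->second.present;
    }

    std::string labelFor(unsigned int userId) const {
        std::lock_guard<std::mutex> lock(mutex_);
        auto it = entries_.find(userId);
        if (it == entries_.end()) return "Speaker " + std::to_string(userId);
        return it->second.name;
    }

private:
    struct Entry {
        std::string name;
        bool present = false;
    };
    std::unordered_map<unsigned int, Entry> entries_;
    mutable std::mutex mutex_;
};
```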

### 6. Graceful Disconnection

```cpp
void Bot::leaveMeeting() {
    // Stop raw data subscriptions
    GetAudioRawdataHelper()->unSubscribe();
    
    // Stop recording if active
    auto recCtl = m_meetingService->GetMeetingRecordingController();
    recCtl->StopRawRecording();
    
    // Leave meeting
    m_meetingService->Leave(LEAVE_MEETING);
    
    // Wait for onMeetingStatusChanged(MEETING_STATUS_ENDED)
}

// Handle unexpected disconnection
void onMeetingStatusChanged(MeetingStatus status, int iResult) {
    if (status == MEETING_STATUS_ENDED || status == MEETING_STATUS_FAILED) {
        cleanup();
        // Optionally reconnect
        if (shouldReconnect) {
            scheduleReconnect();
        }
    }
}
```
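`shouldReconnect` and `scheduleReconnect()` are left to your application. One possible policy is capped exponential backoff that skips meetings that ended normally. A minimal sketch; the function names, the 2-second base, the 60-second cap, and the 8-attempt limit are all assumptions.

```cpp
#include <algorithm>
#include <chrono>

constexpr unsigned kMaxAttempts = 8;  // Assumed retry limit

// Hypothetical policy: never rejoin a meeting that ended normally.
bool shouldRetry(bool endedNormally, unsigned attempt) {
    return !endedNormally && attempt < kMaxAttempts;
}

// Doubles an assumed 2-second base per attempt, capped at 60 seconds.
std::chrono::seconds reconnectDelay(unsigned attempt) {
    const long long doubled = 2LL << std::min(attempt, 5u);  // Clamp to avoid overflow
    return std::chrono::seconds(std::min(doubled, 60LL));
}
```

With many bots, adding random jitter to the delay helps avoid synchronized reconnects after a shared outage.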

## Scaling Considerations

| Consideration | Recommendation |
|---------------|----------------|
| **Bot per meeting** | 1 bot instance per meeting (SDK limitation) |
| **Container deployment** | Use Kubernetes with 1 pod per bot |
| **Resource allocation** | 2-4 GB RAM, 1-2 CPU cores per bot |
| **Queue management** | Use message queue (Redis, RabbitMQ) for bot assignments |
| **Health monitoring** | Implement heartbeat checks for bot instances |
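The one-bot-per-meeting rule and heartbeat checks can share the same bookkeeping. A minimal single-threaded, in-memory sketch; `BotRegistry` is hypothetical, and a production scheduler would likely keep this state in a shared store such as Redis.

```cpp
#include <cstdint>
#include <map>
#include <string>
#include <vector>

// Hypothetical scheduler state. Assumption: timestamps are in seconds.
class BotRegistry {
public:
    // Returns false if the meeting already has a bot.
    bool assign(const std::string& meetingId, std::int64_t now) {
        return lastSeen_.emplace(meetingId, now).second;
    }

    // Records a heartbeat; unknown meetings are ignored.
    void heartbeat(const std::string& meetingId, std::int64_t now) {
        auto it = lastSeen_.find(meetingId);
        if (it != lastSeen_.end()) it->second = now;
    }

    // Removes silent bots and returns their meetings for re-queueing.
    std::vector<std::string> reapStale(std::int64_t now, std::int64_t timeoutSec) {
        std::vector<std::string> stale;
        for (auto it = lastSeen_.begin(); it != lastSeen_.end();) {
            if (now - it->second > timeoutSec) {
                stale.push_back(it->first);
                it = lastSeen_.erase(it);
            } else {
                ++it;
            }
        }
        return stale;
    }

private:
    std::map<std::string, std::int64_t> lastSeen_;  // Meeting ID -> last heartbeat
};
```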

## Meeting SDK vs Video SDK for Bots

| Aspect | Meeting SDK | Video SDK |
|--------|-------------|-----------|
| Joins | Zoom meetings | Video SDK sessions |
| Features | Full meeting features | Core video features |
| Use case | Meeting bots, recording | Custom video apps, telehealth |

- **Choose Meeting SDK** for joining existing Zoom meetings and building transcription bots
- **Choose Video SDK** for custom video sessions you control and BYOS (bring your own storage) recording

## Detailed Platform Guides

### Meeting SDK (Linux) - Recommended for Bots
- **[Meeting SDK Linux - Quick Start](../../meeting-sdk/linux/linux.md)** - Complete setup guide
- **[High-Level Bot Scenarios](../../meeting-sdk/linux/concepts/high-level-scenarios.md)** - Production architectures
- **[Resilient Bot Pattern](../../meeting-sdk/linux/meeting-sdk-bot.md)** - Retry logic, OBF tokens
- **[Linux Platform Reference](../../meeting-sdk/linux/references/linux-reference.md)** - Dependencies, Docker, troubleshooting

### Specific Use Cases
- **[Transcription Bot (Linux)](transcription-bot-linux.md)** - Step-by-step transcription bot guide
- **[AI Integration](ai-integration.md)** - AI-powered meeting analysis
- **[Real-time Media Streams](real-time-media-streams.md)** - RTMS alternative (invisible bots)

## Resources

- **Meeting SDK Linux Docs**: https://developers.zoom.us/docs/meeting-sdk/linux/
- **Meeting SDK Linux API**: https://marketplacefront.zoom.us/sdk/meeting/linux/
- **Headless Sample (Modern)**: https://github.com/zoom/meetingsdk-headless-linux-sample
- **Raw Recording Sample (Traditional)**: https://github.com/zoom/meetingsdk-linux-raw-recording-sample
- **RTMS (Alternative)**: https://developers.zoom.us/docs/rtms/
