# Meeting Details with Event Subscription

Retrieve meeting details and subscribe to real-time meeting events.

## Overview

This is a common integration pattern: fetch meeting information through the REST API, then receive real-time webhook updates when the meeting starts or ends and when participants join or leave.

For implementation-heavy orchestration patterns (token refresh locks, retries, queue-based webhook handling, circuit-breaker and reconciliation fallbacks), see:
- [../references/automatic-skill-chaining-rest-webhooks.md](../references/automatic-skill-chaining-rest-webhooks.md)
- [../references/meeting-webhooks-oauth-refresh-orchestration.md](../references/meeting-webhooks-oauth-refresh-orchestration.md)
- [../references/distributed-meeting-fallback-architecture.md](../references/distributed-meeting-fallback-architecture.md)

## Skills Needed

| Order | Skill | Purpose |
|-------|-------|---------|
| 1 | **zoom-rest-api** | Retrieve meeting details |
| 2 | **webhooks** | Subscribe to and receive meeting events |

## Skill Chaining Flow

```
┌─────────────────────────────────────────────────────────────────────────┐
│                        COMPLETE INTEGRATION FLOW                        │
└─────────────────────────────────────────────────────────────────────────┘

SETUP PHASE (One-time):
┌─────────────────────────────────────────────────────────────────────────┐
│ 1. Configure Event Subscriptions (Marketplace Portal or API)            │
│    └── Subscribe to: meeting.started, meeting.ended,                    │
│        meeting.participant_joined, meeting.participant_left             │
└─────────────────────────────────────────────────────────────────────────┘
                                    │
                                    ▼
RUNTIME PHASE:
┌─────────────────────────────────────────────────────────────────────────┐
│ 2. GET Meeting Details (zoom-rest-api)                                  │
│    └── GET /meetings/{meetingId}                                        │
│    └── Store meeting info (topic, host, settings, join_url)             │
└─────────────────────────────────────────────────────────────────────────┘
                                    │
                                    ▼
┌─────────────────────────────────────────────────────────────────────────┐
│ 3. Receive Meeting Events (webhooks)                                    │
│    └── meeting.started → Update status, notify users                    │
│    └── meeting.participant_joined → Track attendance                    │
│    └── meeting.participant_left → Log departure time                    │
│    └── meeting.ended → Finalize records, trigger post-processing        │
└─────────────────────────────────────────────────────────────────────────┘
```

## Prerequisites

- Zoom app with OAuth or Server-to-Server OAuth
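- Scopes: `meeting:read` for the REST API (the exact name varies by app type and scope model, so confirm it on the Get a meeting endpoint reference)
- Event subscriptions configured for meeting events
- Publicly reachable HTTPS endpoint for receiving webhooks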
- **See [Authorization Patterns](../references/authorization-patterns.md)** for scope validation and permission checking
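
Checking scopes at startup turns a confusing permission error into a clear message. This is a minimal sketch; the token response lists granted scopes in a space-separated `scope` string. The helper `findMissingScopes` is hypothetical.

```javascript
// Each inner array lists interchangeable scopes; holding any one satisfies it.
const REQUIRED_SCOPES = [['meeting:read']];

/**
 * Hypothetical helper: return the scope groups the token does not satisfy.
 * tokenResponse.scope is a space-separated string.
 */
function findMissingScopes(tokenResponse, requiredGroups) {
  const granted = new Set(
    (tokenResponse.scope || '').split(' ').filter(Boolean)
  );
  return requiredGroups.filter(group => !group.some(scope => granted.has(scope)));
}

// Usage with a made-up token response
const missing = findMissingScopes({ scope: 'user:read meeting:read' }, REQUIRED_SCOPES);
console.log(missing.length === 0 ? 'Scopes OK' : `Missing: ${JSON.stringify(missing)}`);
```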

## Step 1: Configure Event Subscriptions

### Option A: Via Marketplace Portal (Recommended for most apps)

1. Go to [marketplace.zoom.us](https://marketplace.zoom.us/) → Your App
2. Navigate to **Feature** → **Event Subscriptions**
3. Click **Add Event Subscription**
4. Configure:
   - **Subscription name**: "Meeting Events"
   - **Event notification endpoint URL**: `https://yourapp.com/webhooks/zoom`
5. Select events:
   - ✅ `meeting.started`
   - ✅ `meeting.ended`
   - ✅ `meeting.participant_joined`
   - ✅ `meeting.participant_left`
6. Validate the endpoint URL (your server must answer the `endpoint.url_validation` challenge), then save and activate

### Option B: Programmatic Setup

Event subscriptions are configured at app creation time in the Marketplace portal. However, you can verify your subscription status via API:

```javascript
// List webhook subscriptions for your app
const response = await fetch(
  'https://api.zoom.us/v2/webhooks',
  {
    headers: { 'Authorization': `Bearer ${accessToken}` }
  }
);

const webhooks = await response.json();
console.log('Active webhooks:', webhooks);
```

## Step 2: Retrieve Meeting Details (zoom-rest-api)

```javascript
const axios = require('axios');

/**
 * Get meeting details from Zoom REST API
 * @param {string} meetingId - The meeting ID
 * @param {string} accessToken - Valid OAuth access token
 * @returns {Promise<Object>} Meeting details
 */
async function getMeetingDetails(meetingId, accessToken) {
  try {
    const response = await axios.get(
      `https://api.zoom.us/v2/meetings/${meetingId}`,
      {
        headers: {
          'Authorization': `Bearer ${accessToken}`
        }
      }
    );
    
    const meeting = response.data;
    
    return {
      id: meeting.id,
      uuid: meeting.uuid,
      topic: meeting.topic,
      type: meeting.type,
      status: meeting.status,
      start_time: meeting.start_time,
      duration: meeting.duration,
      timezone: meeting.timezone,
      host_id: meeting.host_id,
      host_email: meeting.host_email,
      join_url: meeting.join_url,
      password: meeting.password,
      settings: meeting.settings
    };
  } catch (error) {
    if (error.response?.status === 404) {
      throw new Error(`Meeting ${meetingId} not found`);
    }
    if (error.response?.status === 401) {
      throw new Error('Invalid or expired access token');
    }
    throw error;
  }
}

// Usage
const meeting = await getMeetingDetails('123456789', accessToken);
console.log(`Meeting: ${meeting.topic}`);
console.log(`Join URL: ${meeting.join_url}`);
console.log(`Host: ${meeting.host_email}`);
```

## Step 3: Handle Meeting Events (webhooks)

```javascript
const express = require('express');
const crypto = require('crypto');

const app = express();
app.use(express.json());

// Store meeting state (use database in production)
const meetingState = new Map();

/**
 * Verify Zoom webhook signature
 */
function verifyWebhookSignature(req, webhookSecret) {
  const signature = req.headers['x-zm-signature'];
  const timestamp = req.headers['x-zm-request-timestamp'];
  const payload = `v0:${timestamp}:${JSON.stringify(req.body)}`;
  
  const expectedSignature = `v0=${crypto
    .createHmac('sha256', webhookSecret)
    .update(payload)
    .digest('hex')}`;
  
  return signature === expectedSignature;
}

/**
 * Handle URL validation challenge (required for new subscriptions)
 */
function handleUrlValidation(req, res, webhookSecret) {
  const hashForValidation = crypto
    .createHmac('sha256', webhookSecret)
    .update(req.body.payload.plainToken)
    .digest('hex');
  
  return res.json({
    plainToken: req.body.payload.plainToken,
    encryptedToken: hashForValidation
  });
}

// Webhook endpoint
app.post('/webhooks/zoom', async (req, res) => {
  const WEBHOOK_SECRET = process.env.ZOOM_WEBHOOK_SECRET;
  
  // 1. Handle URL validation challenge
  if (req.body.event === 'endpoint.url_validation') {
    return handleUrlValidation(req, res, WEBHOOK_SECRET);
  }
  
  // 2. Verify webhook signature
  if (!verifyWebhookSignature(req, WEBHOOK_SECRET)) {
    console.error('Invalid webhook signature');
    return res.status(401).send('Invalid signature');
  }
  
  // 3. Process meeting events
  const { event, payload } = req.body;
  const meetingId = String(payload.object.id);
  
  console.log(`Received event: ${event} for meeting ${meetingId}`);
  
  try {
    switch (event) {
      case 'meeting.started':
        await handleMeetingStarted(meetingId, payload);
        break;
      case 'meeting.ended':
        await handleMeetingEnded(meetingId, payload);
        break;
      case 'meeting.participant_joined':
        await handleParticipantJoined(meetingId, payload);
        break;
      case 'meeting.participant_left':
        await handleParticipantLeft(meetingId, payload);
        break;
      default:
        console.log(`Unhandled event: ${event}`);
    }
    
    res.status(200).send();
  } catch (error) {
    console.error(`Error handling ${event}:`, error);
    // Returning 200 stops Zoom from retrying, so this event is lost unless
    // you persist it here for investigation and reprocessing
    res.status(200).send();
  }
});

// Event handlers
async function handleMeetingStarted(meetingId, payload) {
  const { object } = payload;
  
  // Initialize meeting state
  meetingState.set(meetingId, {
    topic: object.topic,
    host_id: object.host_id,
    start_time: object.start_time,
    participants: [],
    status: 'in_progress'
  });
  
  console.log(`✅ Meeting started: ${object.topic} (ID: ${meetingId})`);
  
  // Optional: Fetch full meeting details for additional context
  // const fullDetails = await getMeetingDetails(meetingId, accessToken);
}

async function handleMeetingEnded(meetingId, payload) {
  const { object } = payload;
  const state = meetingState.get(meetingId);
  
  if (state) {
    state.status = 'ended';
    state.end_time = object.end_time;
    state.duration = object.duration;
    
    console.log(`🏁 Meeting ended: ${state.topic}`);
    console.log(`   Duration: ${state.duration} minutes`);
    console.log(`   Total participants: ${state.participants.length}`);
    
    // Trigger post-meeting processing
    await processMeetingRecords(meetingId, state);
  }
}

async function handleParticipantJoined(meetingId, payload) {
  const { object } = payload;
  const participant = object.participant;
  const state = meetingState.get(meetingId);
  
  if (state) {
    state.participants.push({
      user_id: participant.user_id,
      user_name: participant.user_name,
      email: participant.email,
      join_time: participant.join_time,
      status: 'in_meeting'
    });
    
    console.log(`👋 ${participant.user_name} joined meeting ${meetingId}`);
  }
}

async function handleParticipantLeft(meetingId, payload) {
  const { object } = payload;
  const participant = object.participant;
  const state = meetingState.get(meetingId);
  
  if (state) {
    const p = state.participants.find(p => p.user_id === participant.user_id);
    if (p) {
      p.leave_time = participant.leave_time;
      p.status = 'left';
    }
    
    console.log(`👋 ${participant.user_name} left meeting ${meetingId}`);
  }
}

async function processMeetingRecords(meetingId, state) {
  // Save to database, generate reports, notify stakeholders, etc.
  console.log('Processing meeting records...');
  
  // Example: Calculate attendance stats
  const attendanceReport = {
    meeting_id: meetingId,
    topic: state.topic,
    duration_minutes: state.duration,
    total_participants: state.participants.length,
    participants: state.participants.map(p => ({
      name: p.user_name,
      email: p.email,
      joined: p.join_time,
      left: p.leave_time || state.end_time
    }))
  };
  
  console.log(JSON.stringify(attendanceReport, null, 2));
  
  // Clean up in-memory state
  meetingState.delete(meetingId);
}

app.listen(3000, () => {
  console.log('Webhook server running on port 3000');
});
```
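
To exercise the handler without starting a real meeting, you can sign test events with the same `v0:{timestamp}:{body}` scheme it verifies. This is a sketch for local testing only: `buildSignedWebhook` and `sendTestEvent` are hypothetical helpers, the payload values are made up, and the Unix-seconds timestamp is an assumption.

```javascript
const crypto = require('crypto');

/**
 * Hypothetical helper: build fetch() options for a signed test webhook.
 * Assumption: the timestamp header holds Unix seconds.
 */
function buildSignedWebhook(secret, event, timestamp = Math.floor(Date.now() / 1000)) {
  // Serialize once so the signed string and the sent body are identical
  const body = JSON.stringify(event);
  const digest = crypto
    .createHmac('sha256', secret)
    .update(`v0:${timestamp}:${body}`)
    .digest('hex');

  return {
    method: 'POST',
    headers: {
      'Content-Type': 'application/json',
      'x-zm-request-timestamp': String(timestamp),
      'x-zm-signature': `v0=${digest}`
    },
    body
  };
}

// Hypothetical helper: post a made-up meeting.started event (Node.js 18+ fetch)
async function sendTestEvent(url, secret) {
  const request = buildSignedWebhook(secret, {
    event: 'meeting.started',
    payload: {
      object: {
        id: '123456789',
        topic: 'Local test',
        host_id: 'test-host',
        start_time: new Date().toISOString()
      }
    }
  });
  const response = await fetch(url, request);
  return response.status;
}
```

With the server running, call `sendTestEvent('http://localhost:3000/webhooks/zoom', process.env.ZOOM_WEBHOOK_SECRET)`. Passing a different secret should exercise the 401 path.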

## Complete Integration Example

```javascript
/**
 * Complete example: Meeting Dashboard Integration
 * 
 * Skills used:
 * 1. zoom-rest-api - Get meeting details
 * 2. webhooks - Real-time event updates
 */

const express = require('express');
const axios = require('axios');
const crypto = require('crypto');

const app = express();
app.use(express.json());

// In-memory store (use Redis/database in production)
const meetings = new Map();

// ============================================
// AUTHENTICATION HELPER
// ============================================

async function getAccessToken() {
  const credentials = Buffer.from(
    `${process.env.ZOOM_CLIENT_ID}:${process.env.ZOOM_CLIENT_SECRET}`
  ).toString('base64');
  
  const response = await axios.post(
    `https://zoom.us/oauth/token?grant_type=account_credentials&account_id=${process.env.ZOOM_ACCOUNT_ID}`,
    null,
    { headers: { 'Authorization': `Basic ${credentials}` } }
  );
  
  return response.data.access_token;
}

// ============================================
// STEP 1: REST API - Get Meeting Details
// ============================================

async function getMeetingDetails(meetingId) {
  const token = await getAccessToken();
  
  const response = await axios.get(
    `https://api.zoom.us/v2/meetings/${meetingId}`,
    { headers: { 'Authorization': `Bearer ${token}` } }
  );
  
  return response.data;
}

// API endpoint to fetch and track a meeting
app.get('/api/meetings/:meetingId', async (req, res) => {
  try {
    const { meetingId } = req.params;
    
    // Get meeting details from Zoom API (zoom-rest-api skill)
    const details = await getMeetingDetails(meetingId);
    
    // Store for tracking (webhook events will update this)
    meetings.set(meetingId, {
      ...details,
      participants: [],
      events: [],
      tracking_status: 'active'
    });
    
    res.json({
      success: true,
      meeting: {
        id: details.id,
        topic: details.topic,
        start_time: details.start_time,
        join_url: details.join_url,
        host_email: details.host_email
      },
      message: 'Meeting tracked. Events will be received via webhook.'
    });
  } catch (error) {
    res.status(error.response?.status || 500).json({
      success: false,
      error: error.message
    });
  }
});

// ============================================
// STEP 2: WEBHOOKS - Receive Meeting Events
// ============================================

function verifyWebhook(req) {
  const signature = req.headers['x-zm-signature'];
  const timestamp = req.headers['x-zm-request-timestamp'];
  const payload = `v0:${timestamp}:${JSON.stringify(req.body)}`;
  const expected = `v0=${crypto
    .createHmac('sha256', process.env.ZOOM_WEBHOOK_SECRET)
    .update(payload)
    .digest('hex')}`;
  
  return signature === expected;
}

app.post('/webhooks/zoom', async (req, res) => {
  // URL validation challenge
  if (req.body.event === 'endpoint.url_validation') {
    const hash = crypto
      .createHmac('sha256', process.env.ZOOM_WEBHOOK_SECRET)
      .update(req.body.payload.plainToken)
      .digest('hex');
    return res.json({
      plainToken: req.body.payload.plainToken,
      encryptedToken: hash
    });
  }
  
  // Verify signature
  if (!verifyWebhook(req)) {
    return res.status(401).send('Invalid signature');
  }
  
  const { event, payload } = req.body;
  const meetingId = String(payload.object.id);
  
  // Get or create meeting record
  let meeting = meetings.get(meetingId);
  if (!meeting) {
    // Meeting wasn't pre-fetched, create minimal record
    meeting = {
      id: meetingId,
      topic: payload.object.topic,
      participants: [],
      events: [],
      tracking_status: 'webhook_only'
    };
    meetings.set(meetingId, meeting);
  }
  
  // Log event
  meeting.events.push({
    type: event,
    timestamp: new Date().toISOString(),
    data: payload
  });
  
  // Update meeting state based on event
  switch (event) {
    case 'meeting.started':
      meeting.status = 'in_progress';
      meeting.actual_start_time = payload.object.start_time;
      console.log(`✅ Meeting started: ${meeting.topic}`);
      break;
      
    case 'meeting.ended':
      meeting.status = 'ended';
      meeting.end_time = payload.object.end_time;
      meeting.actual_duration = payload.object.duration;
      console.log(`🏁 Meeting ended: ${meeting.topic} (${meeting.actual_duration} min)`);
      break;
      
    case 'meeting.participant_joined':
      meeting.participants.push({
        ...payload.object.participant,
        status: 'in_meeting'
      });
      console.log(`👋 ${payload.object.participant.user_name} joined`);
      break;
      
    case 'meeting.participant_left':
      const p = meeting.participants.find(
        p => p.user_id === payload.object.participant.user_id
      );
      if (p) {
        p.status = 'left';
        p.leave_time = payload.object.participant.leave_time;
      }
      console.log(`👋 ${payload.object.participant.user_name} left`);
      break;
  }
  
  res.status(200).send();
});

// ============================================
// STEP 3: Query Meeting Status
// ============================================

app.get('/api/meetings/:meetingId/status', (req, res) => {
  const meeting = meetings.get(req.params.meetingId);
  
  if (!meeting) {
    return res.status(404).json({ error: 'Meeting not tracked' });
  }
  
  res.json({
    id: meeting.id,
    topic: meeting.topic,
    status: meeting.status || 'scheduled',
    participants_in_meeting: meeting.participants.filter(p => p.status === 'in_meeting').length,
    total_participants: meeting.participants.length,
    events_count: meeting.events.length,
    last_event: meeting.events[meeting.events.length - 1]?.type
  });
});

// ============================================
// START SERVER
// ============================================

app.listen(3000, () => {
  console.log('Server running on port 3000');
  console.log('');
  console.log('Endpoints:');
  console.log('  GET  /api/meetings/:id        - Fetch & track meeting (zoom-rest-api)');
  console.log('  GET  /api/meetings/:id/status - Get meeting status');
  console.log('  POST /webhooks/zoom           - Webhook receiver (webhooks)');
});
```
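
The example's `getAccessToken` requests a new token on every API call. One way to avoid that is a small cache that reuses the token until shortly before expiry and shares one refresh between concurrent callers. This is a minimal single-process sketch: `createTokenCache`, its options, and the 60-second margin are hypothetical, and it assumes `fetchToken` resolves to the token response with `access_token` and `expires_in` (seconds).

```javascript
/**
 * Hypothetical helper: cache an access token and deduplicate refreshes.
 * Assumption: fetchToken() resolves to { access_token, expires_in } (seconds).
 */
function createTokenCache(fetchToken, { marginMs = 60000, now = Date.now } = {}) {
  let token = null;
  let expiresAt = 0;
  let inFlight = null;

  async function refresh() {
    const { access_token, expires_in } = await fetchToken();
    token = access_token;
    // Treat the token as expired a little early to absorb clock skew and latency
    expiresAt = now() + expires_in * 1000 - marginMs;
    return token;
  }

  return {
    async get() {
      if (token && now() < expiresAt) return token;
      // Concurrent callers await the same refresh instead of starting their own
      if (!inFlight) {
        inFlight = refresh().finally(() => { inFlight = null; });
      }
      return inFlight;
    },
    // Call after a 401 so the next get() fetches a fresh token
    invalidate() {
      token = null;
    }
  };
}
```

To use it, have the token request return `response.data` rather than only `access_token`, pass that function to `createTokenCache`, and call `await tokens.get()` on the result before each API request.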

## Meeting Event Types Reference

| Event | Trigger | Key Payload Fields |
|-------|---------|-------------------|
| `meeting.started` | Host starts meeting | `id`, `topic`, `host_id`, `start_time` |
| `meeting.ended` | Meeting ends | `id`, `end_time`, `duration` |
| `meeting.participant_joined` | User joins | `participant.user_id`, `participant.user_name`, `participant.join_time` |
| `meeting.participant_left` | User leaves | `participant.user_id`, `participant.leave_time` |
| `meeting.sharing_started` | Screen share begins | `participant`, `sharing_details` |
| `meeting.sharing_ended` | Screen share ends | `participant` |
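
The table's fields live under `payload.object`, so they can double as a guard that runs before the event handlers. This sketch covers the four subscribed events; `missingKeyFields` is a hypothetical helper, and treating every listed field as required is an assumption you may want to relax.

```javascript
// Field paths relative to payload.object, taken from the table
// Assumption: every listed field is required for the handlers to work
const KEY_FIELDS = {
  'meeting.started': ['id', 'topic', 'host_id', 'start_time'],
  'meeting.ended': ['id', 'end_time', 'duration'],
  'meeting.participant_joined': [
    'participant.user_id', 'participant.user_name', 'participant.join_time'
  ],
  'meeting.participant_left': ['participant.user_id', 'participant.leave_time']
};

// Hypothetical helper: list the key fields absent from a webhook body
function missingKeyFields(body) {
  const object = body.payload?.object;
  const paths = KEY_FIELDS[body.event] || [];
  return paths.filter(path =>
    // Walk dotted paths such as 'participant.user_id' without throwing
    path.split('.').reduce((value, key) => value?.[key], object) === undefined
  );
}

// Usage with a made-up, incomplete payload
console.log(missingKeyFields({
  event: 'meeting.participant_left',
  payload: { object: { participant: { user_id: '42' } } }
})); // [ 'participant.leave_time' ]
```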

## Error Handling

### Common Errors and Solutions

| Error | Cause | Solution |
|-------|-------|----------|
| 404 on `GET /meetings/{meetingId}` | Invalid or deleted meeting ID | Verify the meeting ID exists |
| 401 on API call | Expired or invalid token | Refresh the access token |
| Invalid webhook signature | Wrong secret or modified payload | Verify `ZOOM_WEBHOOK_SECRET` matches the app's secret token |
| Missing events | Subscription not active | Check Event Subscriptions in Marketplace |
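
A signature failure has two likely causes, and comparing the raw body against a re-serialized copy can tell them apart. This is an offline debugging sketch, not request-path code (it uses plain `===`); `diagnoseSignature` is hypothetical and the secret, timestamp, and body are made up.

```javascript
const crypto = require('crypto');

// Same v0:{timestamp}:{body} scheme the webhook handlers verify
function sign(secret, timestamp, body) {
  const digest = crypto
    .createHmac('sha256', secret)
    .update(`v0:${timestamp}:${body}`)
    .digest('hex');
  return `v0=${digest}`;
}

// Hypothetical debugging helper: which form of the body matches the header?
function diagnoseSignature(secret, timestamp, rawBody, receivedSignature) {
  const reserialized = JSON.stringify(JSON.parse(rawBody));
  return {
    rawMatches: sign(secret, timestamp, rawBody) === receivedSignature,
    reserializedMatches: sign(secret, timestamp, reserialized) === receivedSignature
  };
}

// Made-up body with whitespace that JSON.stringify does not preserve
const rawBody = '{"event": "meeting.started"}';
const header = sign('test-secret', '1700000000', rawBody);
console.log(diagnoseSignature('test-secret', '1700000000', rawBody, header));
// { rawMatches: true, reserializedMatches: false }
```

If only the raw form matches, verify against the raw body. If neither matches, suspect the secret, the timestamp, or a proxy rewriting the request.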

### Retry Logic for REST API

```javascript
async function getMeetingWithRetry(meetingId, maxRetries = 3) {
  for (let attempt = 1; attempt <= maxRetries; attempt++) {
    try {
      return await getMeetingDetails(meetingId);
    } catch (error) {
      if (error.response?.status === 429) {
        // Rate limited - wait and retry
        const retryAfter = error.response.headers['retry-after'] || 1;
        await new Promise(r => setTimeout(r, retryAfter * 1000));
        continue;
      }
      if (error.response?.status === 401 && attempt < maxRetries) {
        // Token expired - refresh and retry
        await refreshAccessToken();
        continue;
      }
      throw error;
    }
  }
}
```
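
A fixed one-second fallback makes many clients retry in lockstep, and `Retry-After` can hold a date instead of a number of seconds. The sketch below handles both header forms and otherwise swaps in exponential backoff with full jitter. `retryDelayMs` and its 500 ms base and 30 s cap are hypothetical values to tune.

```javascript
/**
 * Hypothetical helper: milliseconds to wait before the next attempt.
 * attempt is 1-based. baseMs and capMs are assumed defaults.
 */
function retryDelayMs(retryAfter, attempt, options = {}) {
  const { baseMs = 500, capMs = 30000, now = Date.now, random = Math.random } = options;

  if (retryAfter) {
    // Numeric form: seconds to wait
    const seconds = Number(retryAfter);
    if (Number.isFinite(seconds)) return Math.max(0, seconds * 1000);

    // Date form: wait until that moment
    const retryAt = Date.parse(retryAfter);
    if (!Number.isNaN(retryAt)) return Math.max(0, retryAt - now());
  }

  // No usable header: pick a random delay below an exponentially growing ceiling
  const ceiling = Math.min(capMs, baseMs * 2 ** (attempt - 1));
  return Math.floor(random() * ceiling);
}

console.log(retryDelayMs('2', 1)); // 2000
console.log(retryDelayMs(undefined, 3, { random: () => 0.5 })); // 1000
```

If the computed delay is very long, failing fast and rescheduling the job is usually better than holding the request open.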

## Best Practices

1. **Fetch meeting details first** - Get context before events arrive
2. **Handle events idempotently** - Webhooks may be delivered multiple times
3. **Use meeting UUID for tracking** - Recurring meetings reuse the meeting ID, while each instance gets its own UUID
4. **Store events for audit** - Log all events for debugging and compliance
5. **Implement retry logic** - REST API calls may fail transiently
6. **Return 200 for webhooks promptly** - A 200 stops retries even on processing errors, so persist the event first or a failure loses it
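
Practices 2, 3, 4, and 6 can be combined into a small inbox that drops duplicates, logs events per meeting UUID, and defers processing so the endpoint can respond quickly. This is a minimal in-memory sketch: `createEventInbox` is hypothetical, and it assumes each body carries an `event_ts` that stays the same across redeliveries and a `payload.object.uuid`.

```javascript
/**
 * Hypothetical in-memory inbox (use a durable store in production).
 * Assumption: event_ts is unchanged when the same event is redelivered.
 */
function createEventInbox() {
  const seen = new Set();      // dedupe keys already accepted
  const auditLog = new Map();  // meeting UUID -> accepted events
  const pending = [];          // events awaiting processing

  function dedupeKey({ event, event_ts, payload }) {
    const { uuid, participant } = payload.object;
    return [event, uuid, participant?.user_id ?? '', event_ts].join('|');
  }

  return {
    // Returns false for a duplicate; the endpoint responds 200 either way
    accept(body) {
      const key = dedupeKey(body);
      if (seen.has(key)) return false;
      seen.add(key);

      const { uuid } = body.payload.object;
      if (!auditLog.has(uuid)) auditLog.set(uuid, []);
      auditLog.get(uuid).push(body);
      pending.push(body);
      return true;
    },
    // Hand all queued events to a worker and empty the queue
    drain: () => pending.splice(0),
    eventsFor: uuid => auditLog.get(uuid) ?? []
  };
}

// Usage with a made-up event delivered twice
const inbox = createEventInbox();
const started = {
  event: 'meeting.started',
  event_ts: 1700000000000,
  payload: { object: { id: '123456789', uuid: 'instance-a' } }
};
console.log(inbox.accept(started)); // true
console.log(inbox.accept(started)); // false
```

In the route, verify the signature, call `inbox.accept(req.body)`, send 200, and let a worker process `inbox.drain()`. A failed event stays in the audit log and can be replayed.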

## Related Use Cases

- **[Recording & Transcription](recording-transcription.md)** - Download recordings after meeting ends
- **[Meeting Automation](meeting-automation.md)** - Create and manage meetings programmatically
- **[Real-Time Media Streams](real-time-media-streams.md)** - Access live audio/video during meeting

## Resources

- **Meetings API**: https://developers.zoom.us/docs/api/rest/reference/zoom-api/methods/#tag/Meetings
- **Webhook Events**: https://developers.zoom.us/docs/api/rest/reference/zoom-api/events/
- **Event Subscriptions**: https://developers.zoom.us/docs/api/rest/webhook-reference/
