# Meeting Links vs Embedding (REST `join_url` vs Meeting SDK)

These frequently asked questions all come from confusing a REST meeting link with joining through the Meeting SDK:

- "Generate Zoom Meeting URLs server-side"
- "Join meeting via API"
- "Can I use the `join_url` inside Meeting SDK?"

## The Decision

### Use `join_url` (Meeting Link) When

- You are sending a user to the Zoom client or Zoom web client.
- You do not need the meeting UI embedded inside your application.
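
A minimal sketch of the link path: create the meeting server-side, read `join_url` from the response, and hand that link to the user. It assumes a `POST /users/{userId}/meetings` endpoint under `https://api.zoom.us/v2`, an OAuth bearer token, `me` as a valid user ID for that token, and a top-level `join_url` field in the response; verify these against the REST API reference. All function names are hypothetical.

```python
import json
import urllib.request

# Assumption: REST API base URL; confirm against the official reference.
API_BASE = "https://api.zoom.us/v2"


def build_create_meeting_request(
    access_token: str, topic: str, user_id: str = "me"
) -> urllib.request.Request:
    """Hypothetical helper: build (but do not send) a create-meeting request."""
    body = json.dumps({"topic": topic}).encode("utf-8")
    return urllib.request.Request(
        # Assumption: endpoint path and the "me" user alias.
        f"{API_BASE}/users/{user_id}/meetings",
        data=body,
        headers={
            "Authorization": f"Bearer {access_token}",
            "Content-Type": "application/json",
        },
        method="POST",
    )


def extract_join_url(response_body: bytes) -> str:
    """Hypothetical helper: read the link a participant opens to join."""
    # Assumption: join_url is a top-level field of the JSON response.
    return json.loads(response_body)["join_url"]


def create_meeting_link(access_token: str, topic: str) -> str:
    """Hypothetical helper: send the request and return the meeting link."""
    request = build_create_meeting_request(access_token, topic)
    with urllib.request.urlopen(request, timeout=10) as response:
        return extract_join_url(response.read())
```

The returned string is meant for a redirect, an email, or a calendar invite. The user joins only when they open it in the Zoom client or web client.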

### Use Meeting SDK When

- You must embed a meeting inside your app.
- You need to control the in-meeting experience programmatically from your own code.

## Common Mistakes

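- Treating the REST `join_url` as a way to join through the Meeting SDK. The link opens the Zoom client or web client; SDK join calls typically take the meeting number, passcode, and an SDK signature instead.
- Expecting a REST API endpoint to "join a user to a meeting". The REST API creates and manages meetings; joining happens in a client (Zoom client, web client, or Meeting SDK).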
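
One way to avoid both mistakes is to make the choice explicit in code, so each path reads only the fields it needs from the create-meeting response. A minimal sketch, assuming the response carries `id` (the meeting number), `password` (the passcode), and `join_url`. The `join_target` helper, its output keys, and the sample values are hypothetical.

```python
def join_target(meeting: dict, embed: bool) -> dict:
    """Hypothetical helper: pick what the frontend needs in order to join."""
    if not embed:
        # Link path: the user opens this URL in the Zoom client or web client.
        return {"mode": "link", "url": meeting["join_url"]}
    # Embed path: pass meeting identifiers to the SDK and leave join_url unused.
    # Assumption: "id" is the meeting number and "password" is the passcode.
    return {
        "mode": "sdk",
        "meeting_number": str(meeting["id"]),
        "passcode": meeting.get("password", ""),
    }


# Hypothetical sample response, trimmed to the fields read by join_target.
meeting = {
    "id": 123456789,
    "password": "abc123",
    "join_url": "https://example.com/j/123456789",
}
link_target = join_target(meeting, embed=False)
sdk_target = join_target(meeting, embed=True)
```

Neither branch joins anyone; both return data that a client then uses to join.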

## Skills Needed

| Order | Skill | Purpose |
|------:|------|---------|
| 1 | **zoom-rest-api** | Create meetings and understand what `join_url` is |
| 2 | **zoom-meeting-sdk** | Embed and join meetings inside your app |

## Links

- `../../rest-api/concepts/meeting-urls-and-sdk-joining.md`
- `../../meeting-sdk/SKILL.md`
- `embed-meetings.md`

