# Minutes Calculation for Billing

Calculate usage minutes for Video SDK sessions and Meeting SDK meetings for billing and cost management.

## Overview

Video SDK usage is billed in **participant-minutes**, while Meeting SDK usage is measured in host minutes. This guide covers how to track and calculate usage for accurate billing projections and cost optimization.

## Skills Needed

- **zoom-rest-api** - Reports API
- **webhooks** - Real-time tracking
- **zoom-video-sdk** - Session Quality API

## Billing Models

| SDK | Billing Unit | Calculation |
|-----|--------------|-------------|
| Video SDK | Participant-minutes | Sum of (each participant's session duration) |
| Meeting SDK | Host minutes | Based on meeting duration, not participant count |

**Example**: A 30-minute Video SDK session with 4 participants who each stay for the whole session = 4 × 30 = 120 participant-minutes.

## Video SDK Usage Tracking

### Method 1: Session Quality API (Recommended)

Most accurate method using Zoom's built-in analytics.

```javascript
const axios = require('axios');

// Get session details including participant minutes
async function getSessionUsage(sessionId) {
  const response = await axios.get(
    `https://api.zoom.us/v2/videosdk/sessions/${sessionId}`,
    {
      headers: { 'Authorization': `Bearer ${accessToken}` }
    }
  );
  
  return {
    sessionName: response.data.session_name,
    startTime: response.data.start_time,
    endTime: response.data.end_time,
    totalMinutes: response.data.duration, // Total session minutes
    participantCount: response.data.participant_count
  };
}

/**
 * Fetch every participant of a session and compute participant-minutes.
 * Follows `next_page_token` so sessions with more than one page are fully counted.
 *
 * @param sessionId - ID interpolated into the participants URL
 * @returns per-participant rows and their total minutes (2 decimal places)
 */
async function getSessionParticipants(sessionId) {
  const rawParticipants = [];
  let nextPageToken;
  
  do {
    const response = await axios.get(
      `https://api.zoom.us/v2/videosdk/sessions/${sessionId}/participants`,
      {
        params: {
          page_size: 300,
          ...(nextPageToken && { next_page_token: nextPageToken })
        },
        headers: { 'Authorization': `Bearer ${accessToken}` }
      }
    );
    rawParticipants.push(...response.data.participants);
    nextPageToken = response.data.next_page_token;
  } while (nextPageToken);
  
  // Calculate participant-minutes
  const now = new Date();
  const participants = rawParticipants.map(p => {
    const joinTime = new Date(p.join_time);
    // Without a leave_time, count up to now; otherwise the total becomes NaN or negative
    const leaveTime = p.leave_time ? new Date(p.leave_time) : now;
    const durationMinutes = (leaveTime - joinTime) / 1000 / 60;
    
    return {
      name: p.user_name,
      joinTime: p.join_time,
      leaveTime: p.leave_time,
      durationMinutes: Math.round(durationMinutes * 100) / 100
    };
  });
  
  const totalParticipantMinutes = participants.reduce(
    (sum, p) => sum + p.durationMinutes, 0
  );
  
  return {
    participants,
    totalParticipantMinutes: Math.round(totalParticipantMinutes * 100) / 100
  };
}

/**
 * Get all sessions in a date range, following `next_page_token` across pages.
 *
 * @param from - range start, passed through as the `from` query parameter
 * @param to - range end, passed through as the `to` query parameter
 * @returns the sessions from every page, in response order
 */
async function getSessionsInRange(from, to) {
  const sessions = [];
  let nextPageToken;
  
  do {
    const response = await axios.get(
      'https://api.zoom.us/v2/videosdk/sessions',
      {
        params: {
          from,
          to,
          page_size: 300,
          ...(nextPageToken && { next_page_token: nextPageToken })
        },
        headers: { 'Authorization': `Bearer ${accessToken}` }
      }
    );
    sessions.push(...response.data.sessions);
    nextPageToken = response.data.next_page_token;
  } while (nextPageToken);
  
  return sessions;
}

/**
 * Sum participant-minutes over every session in a calendar month.
 *
 * @param year - calendar year
 * @param month - 1-based month number
 * @returns period label, session count, rounded total minutes and per-session rows
 */
async function calculateMonthlyUsage(year, month) {
  const period = `${year}-${String(month).padStart(2, '0')}`;
  // Day 0 of the following (0-based) month is the last day of this one
  const daysInMonth = new Date(year, month, 0).getDate();

  const sessionList = await getSessionsInRange(`${period}-01`, `${period}-${daysInMonth}`);

  // Sessions are fetched one at a time
  const rows = [];
  for (const { id, session_name, start_time } of sessionList) {
    const { totalParticipantMinutes } = await getSessionParticipants(id);
    rows.push({
      sessionId: id,
      sessionName: session_name,
      date: start_time,
      participantMinutes: totalParticipantMinutes
    });
  }

  const minutes = rows.reduce((sum, row) => sum + row.participantMinutes, 0);

  return {
    period,
    totalSessions: sessionList.length,
    totalParticipantMinutes: Math.round(minutes),
    sessions: rows
  };
}
```

### Method 2: Real-Time Webhook Tracking

Track usage in real-time as sessions happen.

```javascript
const express = require('express');
const app = express();

// In-memory storage (use database in production)
const activeSessions = new Map();
const usageRecords = [];

// Webhook event name -> handler
const SESSION_EVENT_HANDLERS = new Map([
  ['session.started', handleSessionStarted],
  ['session.ended', handleSessionEnded],
  ['session.participant_joined', handleParticipantJoined],
  ['session.participant_left', handleParticipantLeft]
]);

// Dispatch each event to its handler; unknown events are ignored but still get a 200.
// NOTE(review): the request is not authenticated here - verify the sender before trusting it for billing
app.post('/webhook', express.json(), (req, res) => {
  const { event, payload } = req.body;
  const handler = SESSION_EVENT_HANDLERS.get(event);

  if (handler) {
    handler(payload);
  }

  res.status(200).send();
});

/**
 * Start tracking a session in `activeSessions`, keyed by its ID,
 * with an empty participant map.
 *
 * @param payload - webhook payload whose `object` holds id, session_name and start_time
 */
function handleSessionStarted(payload) {
  const { id, session_name: sessionName, start_time: startedAt } = payload.object;

  const tracked = {
    sessionId: id,
    sessionName,
    startTime: new Date(startedAt),
    participants: new Map()
  };

  activeSessions.set(id, tracked);
}

/**
 * Finalize a tracked session: total its participant-minutes, append a row to
 * `usageRecords`, and remove it from `activeSessions`. Untracked sessions are ignored.
 *
 * @param payload - webhook payload whose `object` holds id and end_time
 */
function handleSessionEnded(payload) {
  const { object } = payload;
  const session = activeSessions.get(object.id);
  if (!session) return;
  
  // Participants who never left are counted up to the session end
  const endTime = new Date(object.end_time);
  let totalMinutes = 0;
  
  session.participants.forEach(participant => {
    if (!participant.leaveTime) {
      participant.leaveTime = endTime;
    }
    const duration = (participant.leaveTime - participant.joinTime) / 1000 / 60;
    totalMinutes += participant.previousMinutes + duration;
  });
  
  // Record usage
  usageRecords.push({
    sessionId: object.id,
    sessionName: session.sessionName,
    startTime: session.startTime,
    endTime,
    totalParticipantMinutes: Math.round(totalMinutes * 100) / 100,
    participantCount: session.participants.size
  });
  
  activeSessions.delete(object.id);
}

/**
 * Record a participant joining a tracked session. On a rejoin with the same
 * participant ID, minutes from earlier stints are kept in `previousMinutes`.
 *
 * @param payload - webhook payload whose `object` holds session_id and participant
 */
function handleParticipantJoined(payload) {
  const { object } = payload;
  const session = activeSessions.get(object.session_id);
  if (!session) return;
  
  const participantId = object.participant.participant_id;
  const joinTime = new Date(object.participant.join_time);
  const previous = session.participants.get(participantId);
  
  // A join that is not newer than the tracked one is a repeat; counting it would double-bill
  if (previous && joinTime <= previous.joinTime) return;
  
  let previousMinutes = previous ? previous.previousMinutes : 0;
  if (previous && previous.leaveTime) {
    previousMinutes += (previous.leaveTime - previous.joinTime) / 1000 / 60;
  }
  
  session.participants.set(participantId, {
    name: object.participant.user_name,
    joinTime,
    leaveTime: null,
    previousMinutes
  });
}

/**
 * Stamp the leave time on a tracked participant.
 * Does nothing when the session or the participant is unknown.
 *
 * @param payload - webhook payload whose `object` holds session_id and participant
 */
function handleParticipantLeft(payload) {
  const { session_id: sessionId, participant: leaving } = payload.object;

  const tracked = activeSessions.get(sessionId);
  if (!tracked) return;

  const entry = tracked.participants.get(leaving.participant_id);
  if (!entry) return;

  entry.leaveTime = new Date(leaving.leave_time);
}

// Report usage records whose start time falls in the current month (server local time)
app.get('/usage/current-month', (req, res) => {
  const today = new Date();
  const year = today.getFullYear();
  const monthIndex = today.getMonth();
  const monthStart = new Date(year, monthIndex, 1);

  const records = [];
  let minutes = 0;
  for (const record of usageRecords) {
    if (new Date(record.startTime) >= monthStart) {
      records.push(record);
      minutes += record.totalParticipantMinutes;
    }
  }

  res.json({
    period: `${year}-${String(monthIndex + 1).padStart(2, '0')}`,
    totalSessions: records.length,
    totalParticipantMinutes: Math.round(minutes),
    records
  });
});
```

### Method 3: Client-Side Tracking

Track locally in your SDK application.

```javascript
// React Native / JavaScript SDK tracking
// Tracks join/leave times per user on the client and totals participant-minutes.
class UsageTracker {
  constructor() {
    this.sessionStart = null;
    this.participants = new Map();
  }
  
  // Mark the start of the local session
  onSessionJoin() {
    this.sessionStart = new Date();
  }
  
  // Start a new stint for the user, keeping minutes from earlier stints on rejoin
  onUserJoin(user) {
    const previous = this.participants.get(user.id);
    let previousMinutes = previous ? previous.previousMinutes : 0;
    if (previous && previous.leaveTime) {
      previousMinutes += (previous.leaveTime - previous.joinTime) / 1000 / 60;
    }
    
    this.participants.set(user.id, {
      name: user.name,
      joinTime: new Date(),
      leaveTime: null,
      previousMinutes
    });
  }
  
  // Close the user's current stint; unknown users are ignored
  onUserLeave(user) {
    const participant = this.participants.get(user.id);
    if (participant) {
      participant.leaveTime = new Date();
    }
  }
  
  // Returns session duration, total participant-minutes and unique user count.
  // Users who have not left are counted up to now.
  calculateUsage() {
    const now = new Date();
    let totalMinutes = 0;
    
    this.participants.forEach(participant => {
      const endTime = participant.leaveTime || now;
      const duration = (endTime - participant.joinTime) / 1000 / 60;
      totalMinutes += participant.previousMinutes + duration;
    });
    
    return {
      // Before onSessionJoin, `now - null` would report minutes since the epoch
      sessionDuration: this.sessionStart ? (now - this.sessionStart) / 1000 / 60 : 0,
      totalParticipantMinutes: Math.round(totalMinutes * 100) / 100,
      participantCount: this.participants.size
    };
  }
  
  // Send to your backend periodically
  async reportUsage() {
    const usage = this.calculateUsage();
    await fetch('/api/usage', {
      method: 'POST',
      headers: { 'Content-Type': 'application/json' },
      body: JSON.stringify(usage)
    });
  }
}
```

```cpp
// Windows/C++ SDK tracking
class UsageTracker : public IZoomVideoSDKDelegate {
private:
    std::chrono::system_clock::time_point sessionStart;
    struct ParticipantUsage {
        std::wstring name;
        std::chrono::system_clock::time_point joinTime;
        std::chrono::system_clock::time_point leaveTime;
        bool hasLeft = false;
    };
    std::map<std::wstring, ParticipantUsage> participants;
    
public:
    void onSessionJoin() override {
        sessionStart = std::chrono::system_clock::now();
    }
    
    void onUserJoin(IZoomVideoSDKUserHelper* helper,
                    IVideoSDKVector<IZoomVideoSDKUser*>* users) override {
        for (int i = 0; i < users->GetCount(); i++) {
            auto user = users->GetItem(i);
            ParticipantUsage usage;
            usage.name = user->getUserName();
            usage.joinTime = std::chrono::system_clock::now();
            participants[user->getUserID()] = usage;
        }
    }
    
    void onUserLeave(IZoomVideoSDKUserHelper* helper,
                     IVideoSDKVector<IZoomVideoSDKUser*>* users) override {
        for (int i = 0; i < users->GetCount(); i++) {
            auto user = users->GetItem(i);
            auto it = participants.find(user->getUserID());
            if (it != participants.end()) {
                it->second.leaveTime = std::chrono::system_clock::now();
                it->second.hasLeft = true;
            }
        }
    }
    
    double calculateTotalMinutes() {
        auto now = std::chrono::system_clock::now();
        double totalMinutes = 0;
        
        for (const auto& [id, participant] : participants) {
            auto endTime = participant.hasLeft ? participant.leaveTime : now;
            auto duration = std::chrono::duration_cast<std::chrono::minutes>(
                endTime - participant.joinTime
            );
            totalMinutes += duration.count();
        }
        
        return totalMinutes;
    }
};
```

## Meeting SDK Usage Tracking

### Reports API for Past Meetings

```javascript
/**
 * Get meeting usage from the Reports API, including every page of participants.
 *
 * @param meetingId - meeting UUID string or numeric meeting ID
 * @returns meeting details, host minutes, total participant-minutes and per-participant rows
 */
async function getMeetingUsage(meetingId) {
  // String() lets numeric meeting IDs through the '/' check
  const id = String(meetingId);
  // Note: Double-encode UUID if it contains / or //
  const encodedId = id.includes('/') 
    ? encodeURIComponent(encodeURIComponent(id))
    : id;
  const headers = { 'Authorization': `Bearer ${accessToken}` };
  
  // Follow next_page_token so large meetings are not cut off at the first page
  const fetchAllParticipants = async () => {
    const all = [];
    let nextPageToken;
    do {
      const response = await axios.get(
        `https://api.zoom.us/v2/report/meetings/${encodedId}/participants`,
        {
          params: {
            page_size: 300,
            ...(nextPageToken && { next_page_token: nextPageToken })
          },
          headers
        }
      );
      all.push(...response.data.participants);
      nextPageToken = response.data.next_page_token;
    } while (nextPageToken);
    return all;
  };
  
  const [meeting, participants] = await Promise.all([
    axios.get(`https://api.zoom.us/v2/report/meetings/${encodedId}`, { headers }),
    fetchAllParticipants()
  ]);
  
  // Calculate participant-minutes
  const participantMinutes = participants.map(p => ({
    name: p.name,
    email: p.user_email,
    durationMinutes: Math.round(p.duration / 60 * 100) / 100 // duration is in seconds
  }));
  
  const totalParticipantMinutes = participantMinutes.reduce(
    (sum, p) => sum + p.durationMinutes, 0
  );
  
  return {
    meetingId,
    topic: meeting.data.topic,
    startTime: meeting.data.start_time,
    endTime: meeting.data.end_time,
    hostMinutes: meeting.data.duration, // Meeting duration in minutes
    totalParticipantMinutes: Math.round(totalParticipantMinutes),
    participantCount: participants.length,
    participants: participantMinutes
  };
}

/**
 * Fetch the daily usage report for a month and total it.
 *
 * @param year - passed through as the `year` query parameter
 * @param month - passed through as the `month` query parameter
 * @returns period label, meeting/minute/participant totals and the raw daily rows
 */
async function getDailyUsageSummary(year, month) {
  const { data } = await axios.get('https://api.zoom.us/v2/report/daily', {
    params: { year, month },
    headers: { 'Authorization': `Bearer ${accessToken}` }
  });
  const days = data.dates;

  let totalMeetings = 0;
  let totalMinutes = 0;
  let totalParticipants = 0;
  for (const { meetings, meeting_minutes, participants } of days) {
    totalMeetings += meetings;
    totalMinutes += meeting_minutes;
    totalParticipants += participants;
  }

  return {
    period: `${year}-${String(month).padStart(2, '0')}`,
    totalMeetings,
    totalMinutes,
    totalParticipants,
    dailyBreakdown: days
  };
}

/**
 * Get a user's meeting report for a date range, following `next_page_token`
 * so all meetings are included in the totals.
 *
 * @param userId - ID interpolated into the report URL
 * @param from - range start, passed through as the `from` query parameter
 * @param to - range end, passed through as the `to` query parameter
 * @returns meeting count, summed durations and the raw meeting rows
 */
async function getUserMeetingReport(userId, from, to) {
  const meetings = [];
  let nextPageToken;
  
  do {
    const response = await axios.get(
      `https://api.zoom.us/v2/report/users/${userId}/meetings`,
      {
        params: {
          from,
          to,
          page_size: 300,
          ...(nextPageToken && { next_page_token: nextPageToken })
        },
        headers: { 'Authorization': `Bearer ${accessToken}` }
      }
    );
    meetings.push(...response.data.meetings);
    nextPageToken = response.data.next_page_token;
  } while (nextPageToken);
  
  const totalMinutes = meetings.reduce((sum, m) => sum + m.duration, 0);
  
  return {
    userId,
    period: { from, to },
    totalMeetings: meetings.length,
    totalHostMinutes: totalMinutes,
    meetings
  };
}
```

### Webhook-Based Tracking

```javascript
// Meeting SDK webhook events
// Handlers are awaited so a failed write returns 500 instead of becoming an
// unhandled rejection after the event was already acknowledged.
app.post('/meeting-webhook', express.json(), async (req, res) => {
  const { event, payload } = req.body;
  
  try {
    switch (event) {
      case 'meeting.started':
        await handleMeetingStarted(payload);
        break;
      case 'meeting.ended':
        await handleMeetingEnded(payload);
        break;
      case 'meeting.participant_joined':
        await handleMeetingParticipantJoined(payload);
        break;
      case 'meeting.participant_left':
        await handleMeetingParticipantLeft(payload);
        break;
    }
  } catch (err) {
    console.error(`Failed to handle webhook event ${event}:`, err);
    res.status(500).send();
    return;
  }
  
  res.status(200).send();
});

/**
 * Persist an ended meeting to `db.meetings` for billing.
 *
 * @param payload - webhook payload whose `object` describes the meeting
 */
async function handleMeetingEnded(payload) {
  const {
    id: meetingId,
    uuid,
    topic,
    host_id: hostId,
    start_time: startTime,
    end_time: endTime,
    duration: durationMinutes,
    participant_count: participantCount
  } = payload.object;

  const row = {
    meetingId,
    uuid,
    topic,
    hostId,
    startTime,
    endTime,
    durationMinutes,
    participantCount
  };

  await db.meetings.insert(row);
}
```

## Cost Estimation

### Video SDK Cost Calculator

```javascript
// Pricing tiers (example - check current Zoom pricing)
// `upTo` is the cumulative upper bound of each tier, in participant-minutes
const PRICING_TIERS = [
  { upTo: 10000, pricePerMinute: 0.0050 },
  { upTo: 50000, pricePerMinute: 0.0040 },
  { upTo: 100000, pricePerMinute: 0.0030 },
  { upTo: Infinity, pricePerMinute: 0.0025 }
];

/**
 * Price a month's minutes by filling each tier in order at that tier's rate.
 *
 * @param participantMinutes - minutes to price
 * @returns the input minutes, the cost rounded to cents, and the currency
 */
function estimateMonthlyCost(participantMinutes) {
  let unpriced = participantMinutes;
  let cost = 0;

  for (let i = 0; i < PRICING_TIERS.length; i++) {
    const { upTo, pricePerMinute } = PRICING_TIERS[i];
    const tierFloor = i === 0 ? 0 : PRICING_TIERS[i - 1].upTo;
    const minutesInTier = Math.min(unpriced, upTo - tierFloor);

    if (minutesInTier <= 0) {
      break;
    }

    cost += minutesInTier * pricePerMinute;
    unpriced -= minutesInTier;
  }

  const estimatedCost = Math.round(cost * 100) / 100;
  return { participantMinutes, estimatedCost, currency: 'USD' };
}

/**
 * Extrapolate month-to-date usage to the full month using the daily average.
 *
 * @param currentUsage - minutes used so far this month
 * @param dayOfMonth - days elapsed, used as the divisor for the average
 * @param daysInMonth - days to project across
 * @returns current usage, rounded average and projection, and the projected cost
 */
function projectMonthlyUsage(currentUsage, dayOfMonth, daysInMonth) {
  const perDay = currentUsage / dayOfMonth;
  const fullMonth = perDay * daysInMonth;

  const dailyAverage = Math.round(perDay);
  const projectedMonthlyUsage = Math.round(fullMonth);
  // Priced from the unrounded projection
  const projectedCost = estimateMonthlyCost(fullMonth);

  return { currentUsage, dailyAverage, projectedMonthlyUsage, projectedCost };
}
```

### Year-to-Date (YTD) Usage

Calculate cumulative usage from the start of the year.

```javascript
// Calculate YTD usage for Video SDK
async function getYTDUsage() {
  const now = new Date();
  const year = now.getFullYear();
  const currentMonth = now.getMonth() + 1;
  
  // Fetch all months in parallel
  const monthPromises = [];
  for (let month = 1; month <= currentMonth; month++) {
    monthPromises.push(calculateMonthlyUsage(year, month));
  }
  
  const monthlyResults = await Promise.all(monthPromises);
  
  // Aggregate YTD totals
  const ytdTotals = monthlyResults.reduce((acc, month) => {
    acc.totalSessions += month.totalSessions;
    acc.totalParticipantMinutes += month.totalParticipantMinutes;
    return acc;
  }, { totalSessions: 0, totalParticipantMinutes: 0 });
  
  // Monthly breakdown for trending
  const monthlyBreakdown = monthlyResults.map(m => ({
    period: m.period,
    sessions: m.totalSessions,
    participantMinutes: m.totalParticipantMinutes
  }));
  
  // Calculate month-over-month growth
  const growthRates = [];
  for (let i = 1; i < monthlyBreakdown.length; i++) {
    const prev = monthlyBreakdown[i - 1].participantMinutes;
    const curr = monthlyBreakdown[i].participantMinutes;
    growthRates.push({
      period: monthlyBreakdown[i].period,
      growthRate: prev > 0 ? ((curr - prev) / prev * 100).toFixed(1) + '%' : 'N/A'
    });
  }
  
  return {
    year,
    asOfDate: now.toISOString().split('T')[0],
    ytdTotals: {
      totalSessions: ytdTotals.totalSessions,
      totalParticipantMinutes: Math.round(ytdTotals.totalParticipantMinutes),
      estimatedCost: estimateMonthlyCost(ytdTotals.totalParticipantMinutes)
    },
    monthlyBreakdown,
    growthRates,
    averageMonthlyUsage: Math.round(ytdTotals.totalParticipantMinutes / currentMonth)
  };
}

/**
 * Calculate year-to-date Meeting SDK usage from the daily Reports API summaries.
 *
 * @returns YTD totals, a per-month breakdown and rounded monthly averages
 */
async function getMeetingSDKYTDUsage() {
  const today = new Date();
  const year = today.getFullYear();
  const monthsElapsed = today.getMonth() + 1;

  // One request per month, January through the current month, in parallel
  const summaries = await Promise.all(
    Array.from({ length: monthsElapsed }, (_, i) => getDailyUsageSummary(year, i + 1))
  );

  const ytdTotals = { totalMeetings: 0, totalMinutes: 0, totalParticipants: 0 };
  const monthlyBreakdown = [];
  for (const { period, totalMeetings, totalMinutes, totalParticipants } of summaries) {
    ytdTotals.totalMeetings += totalMeetings;
    ytdTotals.totalMinutes += totalMinutes;
    ytdTotals.totalParticipants += totalParticipants;
    monthlyBreakdown.push({
      period,
      meetings: totalMeetings,
      minutes: totalMinutes,
      participants: totalParticipants
    });
  }

  const perMonth = total => Math.round(total / monthsElapsed);

  return {
    year,
    asOfDate: today.toISOString().split('T')[0],
    ytdTotals,
    monthlyBreakdown,
    averageMonthly: {
      meetings: perMonth(ytdTotals.totalMeetings),
      minutes: perMonth(ytdTotals.totalMinutes),
      participants: perMonth(ytdTotals.totalParticipants)
    }
  };
}

/**
 * Compare this year's YTD participant-minutes with January through the
 * same month number of the previous year.
 *
 * @returns both totals and the year-over-year change as a percentage string
 */
async function getYTDComparison() {
  const today = new Date();
  const thisYear = today.getFullYear();
  const priorYear = thisYear - 1;
  const currentMonth = today.getMonth() + 1;

  const { ytdTotals } = await getYTDUsage();
  const currentMinutes = ytdTotals.totalParticipantMinutes;

  const priorMonths = await Promise.all(
    Array.from({ length: currentMonth }, (_, i) => calculateMonthlyUsage(priorYear, i + 1))
  );

  let priorMinutes = 0;
  for (const { totalParticipantMinutes } of priorMonths) {
    priorMinutes += totalParticipantMinutes;
  }

  // Avoid dividing by zero when the prior year has no usage
  let yearOverYearChange = 'N/A (no prior year data)';
  if (priorMinutes > 0) {
    const percent = (currentMinutes - priorMinutes) / priorMinutes * 100;
    yearOverYearChange = percent.toFixed(1) + '%';
  }

  return {
    currentYear: { year: thisYear, totalParticipantMinutes: currentMinutes },
    previousYear: {
      year: priorYear,
      totalParticipantMinutes: Math.round(priorMinutes),
      note: `Same period (Jan-${currentMonth})`
    },
    yearOverYearChange
  };
}

// Project full year usage based on YTD
function projectAnnualUsage(ytdMinutes, currentMonth) {
  const monthsRemaining = 12 - currentMonth;
  const monthlyAverage = ytdMinutes / currentMonth;
  const projectedRemaining = monthlyAverage * monthsRemaining;
  const projectedAnnual = ytdMinutes + projectedRemaining;
  
  return {
    ytdMinutes: Math.round(ytdMinutes),
    projectedAnnualMinutes: Math.round(projectedAnnual),
    projectedAnnualCost: estimateMonthlyCost(projectedAnnual),
    monthlyAverage: Math.round(monthlyAverage),
    confidence: currentMonth >= 6 ? 'high' : currentMonth >= 3 ? 'medium' : 'low'
  };
}
```

### Usage Dashboard

```javascript
/**
 * Build a usage dashboard for the current month.
 *
 * @returns current usage and cost, full-month projection, comparison with the
 *   previous month ('N/A' when it had no usage) and the 10 largest sessions
 */
async function getUsageDashboard() {
  const now = new Date();
  const year = now.getFullYear();
  const month = now.getMonth() + 1;
  const dayOfMonth = now.getDate();
  const daysInMonth = new Date(year, month, 0).getDate();
  
  // Get current month usage
  const usage = await calculateMonthlyUsage(year, month);
  
  // Calculate projections
  const projection = projectMonthlyUsage(
    usage.totalParticipantMinutes,
    dayOfMonth,
    daysInMonth
  );
  
  // Get previous month for comparison
  const prevMonth = month === 1 ? 12 : month - 1;
  const prevYear = month === 1 ? year - 1 : year;
  const previousUsage = await calculateMonthlyUsage(prevYear, prevMonth);
  
  // Guard the division so an empty previous month does not yield "Infinity%" or "NaN%"
  const prevMinutes = previousUsage.totalParticipantMinutes;
  const monthOverMonthChange = prevMinutes > 0
    ? ((usage.totalParticipantMinutes - prevMinutes) / prevMinutes * 100).toFixed(1) + '%'
    : 'N/A';
  
  return {
    currentMonth: {
      period: usage.period,
      totalSessions: usage.totalSessions,
      totalParticipantMinutes: usage.totalParticipantMinutes,
      estimatedCost: estimateMonthlyCost(usage.totalParticipantMinutes)
    },
    projection: {
      projectedMinutes: projection.projectedMonthlyUsage,
      projectedCost: projection.projectedCost,
      dailyAverage: projection.dailyAverage
    },
    previousMonth: {
      period: previousUsage.period,
      totalParticipantMinutes: prevMinutes,
      monthOverMonthChange
    },
    // Copy first because sort() mutates in place
    topSessions: [...usage.sessions]
      .sort((a, b) => b.participantMinutes - a.participantMinutes)
      .slice(0, 10)
  };
}
```

## Best Practices

### Accurate Tracking

1. **Use webhooks for real-time**: More accurate than periodic API polling
2. **Handle reconnections**: Participants may disconnect and rejoin
3. **Account for time zones**: Store all times in UTC
4. **Deduplicate participants**: The same user may rejoin multiple times; count them once, but sum the minutes from every join

### Cost Optimization

1. **Monitor daily usage**: Set up alerts for unusual spikes
2. **Track by use case**: Identify which features consume most minutes
3. **Optimize session duration**: Encourage efficient meetings
4. **Review participant patterns**: Identify inactive participants

### Data Retention

| Data Source | Retention Period |
|-------------|------------------|
| Session Quality API | 30 days |
| Reports API (meetings) | 12 months |
| Reports API (participants) | 1 month |
| Webhook events | Store your own |

## Related Resources

- **Video SDK Session Quality**: https://developers.zoom.us/docs/video-sdk/session-quality/
- **Reports API**: https://developers.zoom.us/docs/api/rest/reference/zoom-api/methods/#tag/Reports
- **Usage reporting guide**: See `usage-reporting-analytics.md`
- **Webhooks reference**: See `webhooks` skill
