# Native Meeting SDK Multi-Platform Delivery

Use this flow when you need to ship the same embedded meeting capability on multiple native stacks (Android, iOS, macOS, Unreal) while keeping behavior and auth patterns consistent.

## When to Use

- You are shipping a shared meeting feature set across multiple native clients.
- You need consistent authentication, signature generation, and role policy across platforms.
- You need version-drift guardrails and staged rollout checks per platform.
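
A version-drift guardrail can be as small as a per-platform check that runs before each rollout stage. This is a minimal sketch, assuming all platforms share a comparable `major.minor.patch` numbering. The version numbers, `MIN_SUPPORTED`, `MAX_MINOR_LAG`, and `rollout_blockers` are hypothetical placeholders, not real SDK versions or Zoom policy.

```python
# Assumption: placeholder thresholds, not real SDK versions or Zoom policy.
MIN_SUPPORTED = (2, 0, 0)
MAX_MINOR_LAG = 1


def parse_version(text: str) -> tuple[int, ...]:
    """Turn "2.4.1" into (2, 4, 1) so versions compare numerically."""
    return tuple(int(part) for part in text.split("."))


def rollout_blockers(matrix: dict[str, dict]) -> dict[str, list[str]]:
    """Hypothetical helper: map each blocked platform to its reasons."""
    versions = {p: parse_version(row["sdk"]) for p, row in matrix.items()}
    newest = max(versions.values())
    blockers = {}
    for platform, version in versions.items():
        reasons = []
        if version < MIN_SUPPORTED:
            reasons.append("below minimum")
        # Drift: an older major, or too many minors behind the newest client.
        if version[0] < newest[0] or newest[1] - version[1] > MAX_MINOR_LAG:
            reasons.append("drift")
        if not matrix[platform]["upgrade_check"]:
            reasons.append("upgrade check failed")
        if reasons:
            blockers[platform] = reasons
    return blockers


# Illustrative data only.
matrix = {
    "android": {"sdk": "2.4.1", "upgrade_check": True},
    "ios": {"sdk": "2.4.0", "upgrade_check": True},
    "macos": {"sdk": "2.3.2", "upgrade_check": False},
    "unreal": {"sdk": "2.1.0", "upgrade_check": True},
}
print(rollout_blockers(matrix))
# {'macos': ['upgrade check failed'], 'unreal': ['drift']}
```

Platforms absent from the result can advance to the next stage, so one lagging client does not hold back the others.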

## Skill Chain

1. [meeting-sdk](../../meeting-sdk/SKILL.md)
2. [meeting-sdk/android](../../meeting-sdk/android/SKILL.md)
3. [meeting-sdk/ios](../../meeting-sdk/ios/SKILL.md)
4. [meeting-sdk/macos](../../meeting-sdk/macos/SKILL.md)
5. [meeting-sdk/unreal](../../meeting-sdk/unreal/SKILL.md)
6. [oauth](../../oauth/SKILL.md)

## Typical Flow

1. Standardize server-side signing and role policy once, and reuse them for every client.
2. Validate the default UI join and start flows as a baseline on each platform.
3. Add platform-specific custom UI features only after every platform passes that baseline.
4. Maintain a version matrix and run upgrade checks per platform before release.
5. Track contradictions between wrapper docs, package artifacts, and API references.
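
Step 1 can be sketched as one server-side signer that all native clients call, so the secret and the role mapping live in a single place. This is a minimal sketch, assuming the SDK accepts an HS256 JWT. The claim names (`appKey`, `mn`, `role`, `tokenExp`), numeric role values, lifetime, and clock-skew margin are assumptions to verify against the Meeting SDK auth docs for each platform. `ROLE_POLICY` and `sign_meeting_jwt` are hypothetical names.

```python
import base64
import hashlib
import hmac
import json
import time

# Assumption: 0 = participant, 1 = host. The app role names are hypothetical.
ROLE_POLICY = {"attendee": 0, "host": 1}


def _b64url(data: bytes) -> str:
    """Base64url without padding, as JWT segments require."""
    return base64.urlsafe_b64encode(data).rstrip(b"=").decode("ascii")


def sign_meeting_jwt(client_id, client_secret, meeting_number, app_role,
                     ttl_seconds=7200, now=None):
    """Hypothetical helper: build an HS256 JWT for one meeting and role."""
    if app_role not in ROLE_POLICY:
        raise PermissionError(f"role not allowed: {app_role}")
    # Assumption: backdate by 30 seconds to tolerate clock skew.
    iat = int(time.time() if now is None else now) - 30
    exp = iat + ttl_seconds
    header = {"alg": "HS256", "typ": "JWT"}
    # Assumption: claim names; confirm which ones each platform requires.
    payload = {
        "appKey": client_id,
        "mn": meeting_number,
        "role": ROLE_POLICY[app_role],
        "iat": iat,
        "exp": exp,
        "tokenExp": exp,
    }
    signing_input = ".".join(
        _b64url(json.dumps(part, separators=(",", ":")).encode("utf-8"))
        for part in (header, payload)
    )
    # Sign "header.payload" with the secret, which never leaves the server.
    digest = hmac.new(
        client_secret.encode("utf-8"),
        signing_input.encode("ascii"),
        hashlib.sha256,
    ).digest()
    return f"{signing_input}.{_b64url(digest)}"


# Placeholder credentials and meeting number.
token = sign_meeting_jwt("demo-id", "demo-secret", "123456789", "attendee")
```

Derive `app_role` from the authenticated server session rather than from the client request; otherwise any client could ask for the host role.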
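
Steps 2 and 3 amount to a gate: custom UI work stays blocked until join and start pass in the default UI on every platform. A rough sketch, assuming test results are collected as a nested mapping; the result shape and helper names are hypothetical.

```python
PLATFORMS = ("android", "ios", "macos", "unreal")
BASELINE_CHECKS = ("join", "start")


def missing_baseline(results: dict[str, dict[str, bool]]) -> list[tuple[str, str]]:
    """Hypothetical helper: list (platform, check) pairs that have not passed."""
    return [
        (platform, check)
        for platform in PLATFORMS
        for check in BASELINE_CHECKS
        # A check with no recorded result counts as not passed.
        if not results.get(platform, {}).get(check, False)
    ]


def custom_ui_allowed(results: dict[str, dict[str, bool]]) -> bool:
    """Hypothetical helper: True only when the baseline passes everywhere."""
    return not missing_baseline(results)


# Illustrative data only (assumed result shape).
results = {
    "android": {"join": True, "start": True},
    "ios": {"join": True, "start": True},
    "macos": {"join": True, "start": True},
    "unreal": {"join": True, "start": False},
}
print(missing_baseline(results))   # [('unreal', 'start')]
print(custom_ui_allowed(results))  # False
```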
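
For step 5, one possible approach is to record what each source claims about a topic and flag topics where the sources disagree. This sketch assumes claims are entered as `(platform, topic, source, value)` tuples; the topics, values, and `find_contradictions` helper are hypothetical and do not describe real SDK discrepancies.

```python
from collections import defaultdict


def find_contradictions(claims):
    """Hypothetical helper: return topics whose sources report different values."""
    grouped = defaultdict(dict)
    for platform, topic, source, value in claims:
        # A later claim from the same source replaces its earlier one.
        grouped[(platform, topic)][source] = value
    return {
        key: by_source
        for key, by_source in grouped.items()
        if len(set(by_source.values())) > 1
    }


# Illustrative data only; "feature_x" and "feature_y" are placeholders.
claims = [
    ("unreal", "feature_x", "wrapper docs", "supported"),
    ("unreal", "feature_x", "package artifact", "missing"),
    ("ios", "feature_y", "API reference", "supported"),
    ("ios", "feature_y", "package artifact", "supported"),
]
conflicts = find_contradictions(claims)
print(list(conflicts))  # [('unreal', 'feature_x')]
```

Keeping the per-source values in the result shows which source to re-check before release.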

## References

- [Meeting SDK Root Skill](../../meeting-sdk/SKILL.md)
- [Android Reference Map](../../meeting-sdk/android/references/android-reference-map.md)
- [iOS Reference Map](../../meeting-sdk/ios/references/ios-reference-map.md)
- [macOS Reference Map](../../meeting-sdk/macos/references/macos-reference-map.md)
- [Unreal Reference Map](../../meeting-sdk/unreal/references/unreal-reference-map.md)
