# Native Video SDK Multi-Platform Delivery

## Goal

Ship one product experience across Android, iOS, macOS, and Unity while keeping token auth, session behavior, and upgrade policies aligned.

## Skills to chain

- [zoom-video-sdk](../../video-sdk/SKILL.md)
- [zoom-video-sdk-android](../../video-sdk/android/SKILL.md)
- [zoom-video-sdk-ios](../../video-sdk/ios/SKILL.md)
- [zoom-video-sdk-macos](../../video-sdk/macos/SKILL.md)
- [zoom-video-sdk-unity](../../video-sdk/unity/SKILL.md)
- [zoom-oauth](../../oauth/SKILL.md)

## Recommended delivery model

1. Standardize the backend token service contract (`sessionName`, `userName`, role/claims) so every client requests tokens the same way.
2. Keep the session state machine consistent across platforms (init -> join -> media -> leave).
3. Pin the SDK version for each platform release and run compatibility checks before rollout.
4. Maintain a per-platform fallback plan for renamed or deprecated APIs.
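
Step 1 can be sketched as a single backend function that all four clients call. This is a minimal sketch of an HS256-signed JWT with the claims `app_key`, `tpc`, `role_type`, and `version`, role values 0 and 1, and a two-hour lifetime. `TokenRequest` and `issue_token` are hypothetical names.

```python
import base64
import hashlib
import hmac
import json
import time
from dataclasses import dataclass
from typing import Optional


@dataclass(frozen=True)
class TokenRequest:
    """Hypothetical shared contract: every platform sends these same fields."""
    sessionName: str
    userName: str
    role: int  # 0 = participant, 1 = host


def _b64url(raw: bytes) -> str:
    # JWT segments use URL-safe base64 without padding.
    return base64.urlsafe_b64encode(raw).rstrip(b"=").decode("ascii")


def issue_token(req: TokenRequest, sdk_key: str, sdk_secret: str,
                ttl_s: int = 7200, now: Optional[int] = None) -> dict:
    """Hypothetical helper: validate the request and return a signed token."""
    if not req.sessionName or not req.userName:
        raise ValueError("sessionName and userName are required")
    if req.role not in (0, 1):
        raise ValueError("unsupported role")

    iat = int(time.time()) if now is None else now
    header = {"alg": "HS256", "typ": "JWT"}
    payload = {
        "app_key": sdk_key,
        "tpc": req.sessionName,
        "role_type": req.role,
        "version": 1,
        "iat": iat,
        "exp": iat + ttl_s,
    }
    signing_input = ".".join(
        _b64url(json.dumps(part, separators=(",", ":")).encode("utf-8"))
        for part in (header, payload)
    )
    # The secret stays on the backend; clients only receive the signed token.
    signature = hmac.new(
        sdk_secret.encode("utf-8"), signing_input.encode("ascii"), hashlib.sha256
    ).digest()
    return {
        "sessionName": req.sessionName,
        "userName": req.userName,
        "token": f"{signing_input}.{_b64url(signature)}",
    }
```

In production, derive or authorize `role` from the authenticated user on the backend instead of trusting the value a client sends.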
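
One way to keep step 2 consistent is to write the lifecycle as an explicit transition table that each platform ports unchanged. The sketch below adds two assumptions to init -> join -> media -> leave: an `IDLE` start state and leaving before media starts. `SessionState` and `SessionMachine` are hypothetical names, not SDK types.

```python
from enum import Enum


class SessionState(Enum):
    """Hypothetical app-level states, independent of any SDK enum."""
    IDLE = "idle"  # assumption: state before the SDK is initialized
    INIT = "init"
    JOIN = "join"
    MEDIA = "media"
    LEAVE = "leave"


# Transition table shared by Android, iOS, macOS, and Unity.
ALLOWED = {
    SessionState.IDLE: {SessionState.INIT},
    SessionState.INIT: {SessionState.JOIN},
    # Assumption: a user may leave before audio or video starts.
    SessionState.JOIN: {SessionState.MEDIA, SessionState.LEAVE},
    SessionState.MEDIA: {SessionState.LEAVE},
    SessionState.LEAVE: set(),
}


class SessionMachine:
    """Hypothetical guard that rejects out-of-order lifecycle calls."""

    def __init__(self) -> None:
        self.state = SessionState.IDLE

    def advance(self, target: SessionState) -> SessionState:
        if target not in ALLOWED[self.state]:
            raise ValueError(f"illegal transition {self.state.value} -> {target.value}")
        self.state = target
        return self.state
```

Running the same transition tests on every client surfaces ordering bugs, such as starting media before join completes, before they ship on a single platform.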

## Failure modes to pre-plan

- Feature gaps between wrapper and native SDKs (especially Unity).
- Event names that drift across SDK versions.
- Token claim changes that break only one platform.
- Permission behavior changes and regressions that differ per OS release.
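
Event naming drift can be contained by mapping raw SDK callbacks to one canonical vocabulary at the platform boundary. A minimal sketch follows; every event name in it is a hypothetical placeholder, not a real SDK callback, and `normalize_event` is an illustrative helper.

```python
# Hypothetical placeholder names; replace with the callbacks of each pinned SDK.
EVENT_ALIASES = {
    "android": {"exampleJoined": "session.joined", "exampleLeft": "session.left"},
    "unity": {
        "ExampleJoin": "session.joined",       # name in an older wrapper build
        "ExampleDidJoin": "session.joined",    # renamed in a newer wrapper build
        "ExampleLeave": "session.left",
    },
}


def normalize_event(platform: str, raw_name: str) -> str:
    """Hypothetical helper: translate a raw event name to its canonical form."""
    try:
        return EVENT_ALIASES[platform][raw_name]
    except KeyError:
        # Fail loudly so an unmapped rename shows up in upgrade testing.
        raise LookupError(f"unmapped event {raw_name!r} on {platform}") from None
```

Keeping both the old and new name in the table lets a rollback build and an upgraded build share the same product logic.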
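
A claim change that breaks only one platform can be caught by a contract test on the token service. This sketch assumes each team records the claims its pinned client depends on; the per-platform split and the `missing_claims` helper are hypothetical.

```python
# Sample per-platform split, not documented per-platform requirements.
REQUIRED_CLAIMS = {
    "android": {"tpc", "role_type", "exp"},
    "ios": {"tpc", "role_type", "exp"},
    "macos": {"tpc", "role_type", "exp"},
    "unity": {"tpc", "role_type", "exp", "user_identity"},
}


def missing_claims(payload: dict) -> dict:
    """Hypothetical helper: map each broken platform to the claims it lacks."""
    report = {}
    for platform, required in REQUIRED_CLAIMS.items():
        missing = sorted(required - payload.keys())
        if missing:
            report[platform] = missing
    return report


# Dropping a claim that only one client still needs flags that client alone.
print(missing_claims({"tpc": "demo", "role_type": 0, "exp": 1}))
# → {'unity': ['user_identity']}
```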

## Output checklist

- Shared auth/token contract spec
- Platform-specific session lifecycle docs
- Upgrade runbook with rollback plan
- Known incompatibility matrix
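
The incompatibility matrix is more useful when it is machine-readable, because it can then gate a rollout. A minimal sketch, assuming the matrix is keyed by platform and pinned SDK version; the version strings, feature names, gaps, and `rollout_blockers` helper are hypothetical placeholders, not real SDK data.

```python
# Hypothetical matrix: (platform, SDK version) -> features known not to work.
KNOWN_GAPS = {
    ("unity", "example-2.0"): {"feature_b"},
    ("macos", "example-1.0"): {"feature_a", "feature_b"},
}


def rollout_blockers(pinned: dict, required_features: set) -> list:
    """Hypothetical gate: list (platform, version, feature) conflicts."""
    blockers = []
    for platform, version in sorted(pinned.items()):
        gaps = KNOWN_GAPS.get((platform, version), set())
        # Only gaps in features this release depends on block the rollout.
        for feature in sorted(gaps & required_features):
            blockers.append((platform, version, feature))
    return blockers


pinned = {"android": "example-2.0", "ios": "example-2.0",
          "macos": "example-2.0", "unity": "example-2.0"}
print(rollout_blockers(pinned, {"feature_a", "feature_b"}))
# → [('unity', 'example-2.0', 'feature_b')]
```

An empty result means no recorded conflict, not proven compatibility, so the matrix complements device testing instead of replacing it.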
