# Pre-built Video UI with UI Toolkit

Add video conferencing to a web app quickly using Zoom's ready-made UI components.

## Use Case

You need to add video conferencing to your web application quickly without building custom UI from scratch. The Zoom Video SDK UI Toolkit provides a complete, production-ready video interface that works across frameworks.

## When to Use UI Toolkit

- ✅ Need video conferencing fast (hours, not weeks)
- ✅ Want Zoom-like UI consistency
- ✅ Don't have resources to build custom video UI
- ✅ Need standard features (chat, share, participants, settings)
- ✅ Want framework-agnostic solution (React, Vue, Angular, vanilla JS)

## When NOT to Use (Use Raw Video SDK Instead)

- ❌ Need complete control over the UI
- ❌ Building a non-standard video experience
- ❌ Need access to raw video/audio data for processing
- ❌ Want a custom rendering pipeline

## Architecture

```
┌─────────────────────────────────────────────────────────────┐
│ Your Web Application                                        │
│                                                             │
│  ┌───────────────────────────────────────────────────────┐  │
│  │  Your Frontend (React/Vue/Angular/Vanilla JS)         │  │
│  │                                                       │  │
│  │  ┌─────────────────────────────────────────────────┐  │  │
│  │  │  Zoom UI Toolkit                                │  │  │
│  │  │  ┌───────────────────────────────────────────┐  │  │  │
│  │  │  │  Pre-built UI Components                  │  │  │  │
│  │  │  │  • Video Grid/Gallery                     │  │  │  │
│  │  │  │  • Control Bar                            │  │  │  │
│  │  │  │  • Chat Panel                             │  │  │  │
│  │  │  │  • Participants List                      │  │  │  │
│  │  │  │  • Settings Panel                         │  │  │  │
│  │  │  └───────────────────────────────────────────┘  │  │  │
│  │  │                                                 │  │  │
│  │  │  ┌───────────────────────────────────────────┐  │  │  │
│  │  │  │  Zoom Video SDK (Underlying Engine)       │  │  │  │
│  │  │  │  • WebRTC                                 │  │  │  │
│  │  │  │  • Media Processing                       │  │  │  │
│  │  │  │  • Session Management                     │  │  │  │
│  │  │  └───────────────────────────────────────────┘  │  │  │
│  │  └─────────────────────────────────────────────────┘  │  │
│  └───────────────────────────────────────────────────────┘  │
│                                                             │
│  ┌───────────────────────────────────────────────────────┐  │
│  │  Your Backend (Node.js/Python/Any)                    │  │
│  │  ┌─────────────────────────────────────────────────┐  │  │
│  │  │  JWT Generation Endpoint                        │  │  │
│  │  │  • Uses Video SDK Secret (NEVER expose!)        │  │  │
│  │  │  • Generates session tokens                     │  │  │
│  │  └─────────────────────────────────────────────────┘  │  │
│  └───────────────────────────────────────────────────────┘  │
└─────────────────────────────────────────────────────────────┘
```
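The key boundary in the diagram is between the backend, which holds the secret, and the frontend, which only ever sees a signed token. A minimal sketch of that split, assuming hypothetical helpers `createTokenEndpoint` and `buildJoinConfig`, an injected `sign` function standing in for a real JWT library, and a direct function call standing in for the HTTP request:

```javascript
// Backend side (hypothetical): the secret stays inside this closure,
// and only the signed token is returned to callers.
function createTokenEndpoint(secret, sign) {
  return function issueToken(sessionName) {
    // Claims trimmed to `tpc` for brevity; a real token needs the full payload
    return { signature: sign({ tpc: sessionName }, secret) };
  };
}

// Frontend side (hypothetical): exchanges a session name for a token
// and builds the config object that is passed to joinSession().
function buildJoinConfig(issueToken, sessionName, userName) {
  const { signature } = issueToken(sessionName);
  return { videoSDKJWT: signature, sessionName, userName };
}
```

Nothing on the frontend side receives the secret, so nothing in the browser bundle can leak it.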

## Implementation

### 1. Install UI Toolkit

```bash
npm install @zoom/videosdk-zoom-ui-toolkit
npm install react@18 react-dom@18  # Required peer dependencies
npm install jsrsasign              # Backend only: used to sign the JWT
```

### 2. Server-Side JWT Generation (Required)

```typescript
// Backend: api/zoom-token/route.ts
import { KJUR } from 'jsrsasign';

export async function POST(request) {
  const { sessionName, role, userName } = await request.json();
  
  const payload = {
    app_key: process.env.ZOOM_VIDEO_SDK_KEY,
    role_type: role, // 0 = participant, 1 = host
    tpc: sessionName,
    version: 1,
    iat: Math.floor(Date.now() / 1000),
    exp: Math.floor(Date.now() / 1000) + 7200 // 2 hours
  };
  
  const token = KJUR.jws.JWS.sign(
    'HS256',
    JSON.stringify({ alg: 'HS256', typ: 'JWT' }),
    JSON.stringify(payload),
    process.env.ZOOM_VIDEO_SDK_SECRET
  );
  
  return Response.json({ signature: token });
}
```
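When a join fails, it can help to inspect the claims the endpoint actually signed. A minimal sketch, assuming hypothetical helpers `decodeJwtPayload` and `findTokenProblems` that check only the claims used above; they decode the token but do not verify its signature, so treat them as debugging aids only:

```javascript
// Hypothetical debugging helper: decodes the payload WITHOUT verifying the signature
function decodeJwtPayload(token) {
  const parts = token.split('.');
  if (parts.length !== 3) throw new Error('Expected header.payload.signature');

  // Convert base64url to padded base64, then decode the bytes as UTF-8 JSON
  const base64 = parts[1].replace(/-/g, '+').replace(/_/g, '/');
  const padded = base64.padEnd(Math.ceil(base64.length / 4) * 4, '=');
  const bytes = Uint8Array.from(atob(padded), (c) => c.charCodeAt(0));
  return JSON.parse(new TextDecoder().decode(bytes));
}

// Hypothetical helper: lists mismatches between the token and the session to join
function findTokenProblems(token, sessionName, nowSeconds = Math.floor(Date.now() / 1000)) {
  const claims = decodeJwtPayload(token);
  const problems = [];
  if (claims.tpc !== sessionName) problems.push('tpc does not match sessionName');
  if (claims.role_type !== 0 && claims.role_type !== 1) problems.push('role_type must be 0 or 1');
  if (!(claims.exp > nowSeconds)) problems.push('exp is missing or in the past');
  return problems;
}
```

An empty array means these three claims look consistent; a wrong key or secret would still only show up at join time.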

### 3. Frontend Integration (React Example)

```typescript
'use client';
import { useEffect, useRef } from 'react';

export default function VideoSession({ sessionName, userName }) {
  const containerRef = useRef<HTMLDivElement>(null);
  const uitoolkitRef = useRef<any>(null);

  useEffect(() => {
    let mounted = true;

    const init = async () => {
      // Fetch JWT from your backend
      const response = await fetch('/api/zoom-token', {
        method: 'POST',
        body: JSON.stringify({ sessionName, userName, role: 1 })
      });
      const { signature } = await response.json();

      // Import UI Toolkit
      const uitoolkitModule = await import('@zoom/videosdk-zoom-ui-toolkit');
      const uitoolkit = uitoolkitModule.default;
      uitoolkitRef.current = uitoolkit;
      
      // @ts-ignore
      await import('@zoom/videosdk-ui-toolkit/dist/videosdk-zoom-ui-toolkit.css');

      if (!mounted || !containerRef.current) return;

      // Configure session
      const config = {
        videoSDKJWT: signature,
        sessionName,
        userName,
        featuresOptions: {
          video: { enable: true },
          audio: { enable: true },
          share: { enable: true },
          chat: { enable: true },
          users: { enable: true },
          settings: { enable: true }
        }
      };

      // Join session
      uitoolkit.joinSession(containerRef.current, config);
      
      uitoolkit.onSessionJoined(() => console.log('Joined'));
      uitoolkit.onSessionClosed(() => console.log('Closed'));
    };

    init();

    return () => {
      mounted = false;
      if (uitoolkitRef.current && containerRef.current) {
        uitoolkitRef.current.closeSession(containerRef.current);
        uitoolkitRef.current.destroy();
      }
    };
  }, [sessionName, userName]);

  return <div ref={containerRef} style={{ width: '100%', height: '100vh' }} />;
}
```

That's it! The component now renders a working conferencing UI with video, audio, screen share, chat, participants, and settings.
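
The same fetch, join, and cleanup flow works outside React components. A minimal vanilla JS sketch, assuming a hypothetical `startVideoSession` wrapper that receives the imported `uitoolkit` object and uses only the toolkit calls from the React example; the `fetchFn` parameter is an addition that makes the wrapper easy to test:

```javascript
// Hypothetical wrapper: joins a session and returns a function that leaves it
async function startVideoSession({ uitoolkit, container, sessionName, userName, fetchFn = fetch }) {
  const response = await fetchFn('/api/zoom-token', {
    method: 'POST',
    headers: { 'Content-Type': 'application/json' },
    body: JSON.stringify({ sessionName, userName, role: 0 }) // 0 = participant
  });
  if (!response.ok) throw new Error(`Token request failed: ${response.status}`);
  const { signature } = await response.json();

  uitoolkit.joinSession(container, {
    videoSDKJWT: signature,
    sessionName,
    userName,
    featuresOptions: { video: { enable: true }, audio: { enable: true } }
  });

  // Guard so repeated calls tear the session down only once
  let stopped = false;
  return function stop() {
    if (stopped) return;
    stopped = true;
    uitoolkit.closeSession(container);
    uitoolkit.destroy();
  };
}
```

Call the returned `stop()` from your framework's teardown hook, such as `onUnmounted` in Vue or `ngOnDestroy` in Angular.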

## Features You Get Out of the Box

| Feature | Description |
|---------|-------------|
| **Video Grid** | Gallery and speaker views with automatic switching |
| **Audio Controls** | Mute/unmute, device selection, background noise suppression |
| **Video Controls** | Camera on/off, device selection, virtual backgrounds |
| **Screen Share** | Share screen/window with annotation support |
| **Chat** | In-session messaging with emoji support |
| **Participants** | User list with host controls (mute, remove, etc.) |
| **Settings** | Device management, quality statistics, theme selection |
| **Reactions** | Emoji reactions and raised hand |

## Customization Options

### Choose Which Features to Enable

```javascript
const config = {
  // ... other config
  featuresOptions: {
    preview: { enable: true },        // Pre-join device check
    video: { enable: true },
    audio: { enable: true },
    share: { enable: true },
    chat: { enable: true },
    users: { enable: true },
    settings: { enable: true },
    virtualBackground: {
      enable: true,
      virtualBackgrounds: [
        { url: '/bg1.jpg', displayName: 'Office' }
      ]
    },
    recording: { enable: false },     // Requires paid plan
    caption: { enable: false },       // Requires paid plan
    theme: {
      enable: true,
      defaultTheme: 'dark'            // 'light' | 'dark' | 'blue' | 'green'
    }
  }
};
```
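
Because `featuresOptions` is a plain object, you can compute it at runtime, for example to enable the paid-plan features only when your account has them. A minimal sketch, assuming a hypothetical `buildFeaturesOptions` helper and a `paidPlan` flag that your app supplies; the option names and theme values come from the config above:

```javascript
const THEMES = ['light', 'dark', 'blue', 'green'];

// Hypothetical helper: `paidPlan` is an assumed flag from your own app settings
function buildFeaturesOptions({ paidPlan = false, theme = 'dark' } = {}) {
  if (!THEMES.includes(theme)) throw new Error(`Unknown theme: ${theme}`);

  // Features that are always on in this sketch
  const options = {};
  for (const name of ['preview', 'video', 'audio', 'share', 'chat', 'users', 'settings']) {
    options[name] = { enable: true };
  }

  // Features marked above as requiring a paid plan
  options.recording = { enable: paidPlan };
  options.caption = { enable: paidPlan };

  options.theme = { enable: true, defaultTheme: theme };
  return options;
}
```

Pass the result as `featuresOptions: buildFeaturesOptions({ paidPlan: true })` in the session config.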

### Two UI Modes

**Composite Mode** (Full UI - Easiest):
```javascript
// A single call renders the complete video UI
uitoolkit.joinSession(container, config);
```

**Component Mode** (Custom Layouts):
```javascript
// Join, then render individual components into containers you position yourself
uitoolkit.joinSession(container, config);
uitoolkit.showControlsComponent(controlsContainer);
uitoolkit.showChatComponent(chatContainer);
uitoolkit.showUsersComponent(usersContainer);
```
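
Both modes start with the same `joinSession` call, so one function can cover them. A minimal sketch, assuming a hypothetical `mountLayout` helper and a `containers` object whose keys (`main`, `controls`, `chat`, `users`) are illustrative names; it only calls the methods shown above:

```javascript
// Hypothetical helper: with only `main` it follows composite mode,
// and each extra container adds the matching component
function mountLayout(uitoolkit, config, containers) {
  const { main, controls, chat, users } = containers;
  if (!main) throw new Error('A main container is required');

  uitoolkit.joinSession(main, config);

  if (controls) uitoolkit.showControlsComponent(controls);
  if (chat) uitoolkit.showChatComponent(chat);
  if (users) uitoolkit.showUsersComponent(users);
}
```

For example, a narrow mobile layout could pass only `main` and `controls`, while a desktop layout passes all four.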

## Related Use Cases

- **[Custom Video Experiences](custom-video.md)** - When you need raw Video SDK for custom UI
- **[Meeting SDK Integration](embed-meetings.md)** - For Zoom Meeting embedding
- **[Real-Time Media Streams](real-time-media-streams.md)** - When you need raw media access

## Related Skills

- **[zoom-ui-toolkit](../../ui-toolkit/SKILL.md)** - Complete UI Toolkit documentation
- **[zoom-video-sdk](../../video-sdk/web/SKILL.md)** - Raw Video SDK (when UI Toolkit isn't enough)
- **[zoom-general](../SKILL.md)** - General Zoom platform knowledge

## Security Best Practices

1. **NEVER expose Video SDK Secret** in frontend code
2. **ALWAYS generate JWT server-side** using the secret
3. **Set appropriate JWT expiration** (1-2 hours typical)
4. **Validate user identity** before generating tokens
5. **Use HTTPS** for production deployments
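
Items 3 and 4 can be enforced in the function that builds the JWT claims, before anything is signed. A minimal sketch, assuming a hypothetical `buildTokenClaims` helper and your own `user` and `session` records (the fields `id`, `name`, `hostId`, and `memberIds` are illustrative, not part of any Zoom API):

```javascript
const MIN_TTL_SECONDS = 3600; // 1 hour
const MAX_TTL_SECONDS = 7200; // 2 hours

// Hypothetical helper: `user` comes from your auth layer, `session` from your database
function buildTokenClaims({
  user,
  session,
  appKey,
  ttlSeconds = MAX_TTL_SECONDS,
  nowSeconds = Math.floor(Date.now() / 1000)
}) {
  if (!user) throw new Error('Not authenticated');

  const isHost = user.id === session.hostId;
  if (!isHost && !session.memberIds.includes(user.id)) {
    throw new Error('User is not allowed to join this session');
  }

  // Clamp the lifetime to the 1-2 hour range
  const ttl = Math.min(Math.max(ttlSeconds, MIN_TTL_SECONDS), MAX_TTL_SECONDS);

  return {
    app_key: appKey,
    role_type: isHost ? 1 : 0, // Decided on the server, never read from the request body
    tpc: session.name,
    version: 1,
    iat: nowSeconds,
    exp: nowSeconds + ttl
  };
}
```

Deriving `role_type` from server-side data prevents a client from promoting itself to host by editing the request.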

## Production Checklist

- [ ] JWT generation is server-side only
- [ ] Proper cleanup on component unmount (`uitoolkit.destroy()`)
- [ ] Error handling for network issues
- [ ] Loading states during JWT fetch
- [ ] Testing across browsers (Chrome, Firefox, Safari, Edge)
- [ ] Mobile responsive testing (if targeting mobile)
- [ ] HTTPS enabled for production
- [ ] Environment variables for SDK credentials
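
The network error handling and loading state items can share one token-fetching function. A minimal sketch, assuming a hypothetical `fetchToken` helper; the state names, retry count, backoff delay, and 10-second timeout are illustrative choices, not toolkit requirements:

```javascript
// Hypothetical helper: reports 'loading' | 'ready' | 'error' through onState
async function fetchToken(body, { fetchFn = fetch, onState = () => {}, retries = 2, delayMs = 500 } = {}) {
  onState('loading');
  let lastError;

  for (let attempt = 0; attempt <= retries; attempt++) {
    // Exponential backoff before each retry: delayMs, 2 * delayMs, ...
    if (attempt > 0) {
      await new Promise((resolve) => setTimeout(resolve, delayMs * 2 ** (attempt - 1)));
    }

    let response;
    try {
      response = await fetchFn('/api/zoom-token', {
        method: 'POST',
        headers: { 'Content-Type': 'application/json' },
        body: JSON.stringify(body),
        signal: AbortSignal.timeout(10000) // Assumed 10-second limit per attempt
      });
    } catch (error) {
      lastError = error; // Network failure or timeout: retry
      continue;
    }

    if (response.ok) {
      const { signature } = await response.json();
      onState('ready');
      return signature;
    }

    lastError = new Error(`Token request failed: ${response.status}`);
    if (response.status < 500) break; // Client errors are not retried
  }

  onState('error');
  throw lastError;
}
```

In React, passing a state setter as `onState` is enough to drive a spinner and an error message.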

## Development Time Comparison

| Approach | Development Time | Effort |
|----------|-----------------|--------|
| **UI Toolkit** | 1-3 days | Low - Drop-in solution |
| **Raw Video SDK** | 2-4 weeks | High - Build all UI |
| **Meeting SDK** | 3-5 days | Medium - Embed Zoom Meetings |

## When You Outgrow UI Toolkit

If you need more customization than the UI Toolkit provides, you have two options:

1. **Access the underlying SDK**:
   ```javascript
   const client = uitoolkit.getClient(); // Get raw Video SDK client
   uitoolkit.on('user-added', (payload) => {
     // Handle a participant joining; 'user-added' is one of 80+ raw SDK events
   });
   ```

2. **Migrate to the raw Video SDK**:
   - Keep your JWT generation endpoint
   - Replace the UI Toolkit with your own UI
   - Reuse the same session/token architecture
   - See [zoom-video-sdk](../../video-sdk/web/SKILL.md) for a migration guide
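
As an example of the first option, raw events can feed your own UI while the toolkit keeps handling media. A minimal sketch, assuming a hypothetical `trackParticipants` helper, a `user-removed` event that mirrors `user-added`, and payloads that are arrays of objects with `userId` and `displayName`; confirm the event names and payload shape against the Video SDK reference for your version:

```javascript
// Hypothetical helper: keeps a userId -> displayName map in sync with SDK events
function trackParticipants(uitoolkit, onChange = () => {}) {
  const roster = new Map();
  const notify = () => onChange([...roster.values()]);

  // Assumed payload shape: [{ userId, displayName }, ...]
  uitoolkit.on('user-added', (payload) => {
    for (const user of payload) roster.set(user.userId, user.displayName);
    notify();
  });

  // Assumed event name and payload shape: [{ userId }, ...]
  uitoolkit.on('user-removed', (payload) => {
    for (const user of payload) roster.delete(user.userId);
    notify();
  });

  return roster;
}
```

The map only reflects events received after the listeners are attached.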

## Common Gotchas

1. **React 18 Required**: The UI Toolkit needs React 18 specifically (not 17 or 19)
2. **CSS Import**: Import `videosdk-zoom-ui-toolkit.css`, or the UI will render unstyled
3. **Cleanup Required**: Always call `destroy()` on unmount to prevent memory leaks
4. **JWT Security**: NEVER put the SDK secret in frontend code; always generate tokens through a server endpoint
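
The React version mismatch is easy to miss after a dependency upgrade, so a startup check can surface it early. A minimal sketch, assuming a hypothetical `assertReact18` helper that you call with `React.version`:

```javascript
// Hypothetical helper: throws unless the major version is 18
function assertReact18(version) {
  const major = Number.parseInt(String(version).split('.')[0], 10);
  if (major !== 18) {
    throw new Error(`UI Toolkit needs React 18, found ${version}`);
  }
}
```

Run `assertReact18(React.version)` once before loading the toolkit so the failure message names the real cause.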

## Resources

- **Skill**: [zoom-ui-toolkit](../../ui-toolkit/SKILL.md)
- **Live Demo**: https://sdk.zoom.com/videosdk-uitoolkit
- **Official Docs**: https://developers.zoom.us/docs/video-sdk/web/ui-toolkit/
- **NPM Package**: https://www.npmjs.com/package/@zoom/videosdk-zoom-ui-toolkit
- **Sample Apps**:
  - React: https://github.com/zoom/videosdk-zoom-ui-toolkit-react-sample
  - Vue.js: https://github.com/zoom/videosdk-zoom-ui-toolkit-vuejs-sample
  - Angular: https://github.com/zoom/videosdk-zoom-ui-toolkit-angular-sample
  - JavaScript: https://github.com/zoom/videosdk-zoom-ui-toolkit-javascript-sample
