# Probe SDK Preflight Readiness Gate

Run Probe SDK before users join or start a meeting or session to detect device, browser, and network issues early.

## When to Use

- You want to reduce failed joins and low-quality first-minute experiences.
- You need a clear pass/warn/fail decision before launching Meeting SDK or Video SDK UX.
- You need structured diagnostics for support workflows.
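
One way to get both a single decision and support-friendly diagnostics is to roll individual checks up into one record, reusing the `allow`/`warn`/`block` labels from the High-Level Flow section. This is a minimal sketch: `CheckResult`, `SupportRecord`, and `buildSupportRecord` are hypothetical app-level names, not Probe SDK API, and the "most severe check wins" rule is an assumption.

```typescript
// Hypothetical app-level types; not part of Probe SDK.
type Decision = "allow" | "warn" | "block";

interface CheckResult {
  check: string; // e.g. "microphone", "network"
  decision: Decision;
  detail: string; // human-readable explanation for support staff
}

interface SupportRecord {
  decision: Decision;
  issues: CheckResult[]; // non-passing checks, most severe first
}

const SEVERITY: Record<Decision, number> = { allow: 0, warn: 1, block: 2 };

// Assumption: the overall decision is the most severe individual decision.
// An empty input yields "allow", so callers should pass every check they ran.
function buildSupportRecord(results: CheckResult[]): SupportRecord {
  const issues = results
    .filter((r) => r.decision !== "allow") // filter() copies, so sort() leaves the input intact
    .sort((a, b) => SEVERITY[b.decision] - SEVERITY[a.decision]);

  return {
    decision: issues.length > 0 ? issues[0].decision : "allow",
    issues,
  };
}
```

The record is plain data, so the UI can render it and support tooling can store it with `JSON.stringify`.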

## Skill Chain

- [probe-sdk](../../probe-sdk/SKILL.md)
- [zoom-meeting-sdk/web](../../meeting-sdk/web/SKILL.md) or [zoom-video-sdk/web](../../video-sdk/web/SKILL.md)
- [zoom-general](../SKILL.md)

## High-Level Flow

1. Request media permissions and enumerate the available devices.
2. Run targeted diagnostics on the selected microphone, camera, and speaker.
3. Run the comprehensive network probe and collect the final report.
4. Apply the readiness policy (`allow`, `warn`, `block`) and present next steps to the user.
5. Launch the meeting or session only when the policy permits it.
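
The steps above can be sketched as a single gate function. `ProbeAdapter` is a hypothetical wrapper you would implement on top of Probe SDK; its methods, the report fields, and the thresholds are illustrative assumptions, not the SDK's API or recommended values.

```typescript
type Decision = "allow" | "warn" | "block";

// Hypothetical adapter over Probe SDK; method and field names are assumptions.
interface ProbeAdapter {
  requestPermissions(): Promise<boolean>;
  listDevices(): Promise<{ mics: string[]; cameras: string[]; speakers: string[] }>;
  testDevice(kind: "mic" | "camera" | "speaker", deviceId: string): Promise<boolean>;
  probeNetwork(): Promise<{ rttMs: number; packetLossPct: number }>;
  cleanup(): Promise<void>;
}

interface GateResult {
  decision: Decision;
  reasons: string[];
}

// Placeholder thresholds (assumption); tune them for your product.
const LIMITS = { warnRttMs: 300, warnLossPct: 2, blockLossPct: 10 };

async function evaluateReadiness(probe: ProbeAdapter): Promise<GateResult> {
  try {
    // Step 1: permissions and device enumeration.
    if (!(await probe.requestPermissions())) {
      return { decision: "block", reasons: ["media permission denied"] };
    }
    const devices = await probe.listDevices();

    // Step 2: test the selected devices (assumption: the first of each kind).
    const works = async (kind: "mic" | "camera" | "speaker", ids: string[]) =>
      ids.length > 0 && (await probe.testDevice(kind, ids[0]));
    const blocks: string[] = [];
    const warnings: string[] = [];
    if (!(await works("mic", devices.mics))) blocks.push("microphone unavailable");
    if (!(await works("camera", devices.cameras))) warnings.push("camera unavailable");
    if (!(await works("speaker", devices.speakers))) warnings.push("speaker unavailable");

    // Step 3: network probe.
    const net = await probe.probeNetwork();
    if (net.packetLossPct >= LIMITS.blockLossPct) blocks.push("severe packet loss");
    else if (net.packetLossPct >= LIMITS.warnLossPct) warnings.push("elevated packet loss");
    if (net.rttMs >= LIMITS.warnRttMs) warnings.push("high latency");

    // Step 4: any blocker wins, then any warning, otherwise allow.
    const decision: Decision =
      blocks.length > 0 ? "block" : warnings.length > 0 ? "warn" : "allow";
    return { decision, reasons: blocks.concat(warnings) };
  } finally {
    // Runs on success, early return, and error alike.
    await probe.cleanup();
  }
}

// Step 5: launch on "allow", or on "warn" once the user confirms.
async function runGate(
  probe: ProbeAdapter,
  confirmWarning: (reasons: string[]) => Promise<boolean>,
  launch: () => Promise<void>,
): Promise<GateResult> {
  const result = await evaluateReadiness(probe);
  const proceed =
    result.decision === "allow" ||
    (result.decision === "warn" && (await confirmWarning(result.reasons)));
  if (proceed) await launch();
  return result;
}
```

Cleanup finishes before `launch` is called, so the probe has released the microphone and camera by the time Meeting SDK or Video SDK asks for them.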

## Risks

- The renderer and the report schema can change across SDK versions.
- Browser support changes over time.
- Incomplete cleanup can leave devices or network connections in use after the probe ends.
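
Small defensive helpers can reduce these risks: detect browser features at runtime instead of relying on version lists, and run every teardown step even if one fails.

```typescript
// The subset of browser globals inspected below; pass `window` in a browser.
interface BrowserEnv {
  navigator?: { mediaDevices?: { getUserMedia?: unknown; enumerateDevices?: unknown } };
  RTCPeerConnection?: unknown;
}

// Browser support: list which of these Web APIs are missing.
function missingCapabilities(env: BrowserEnv): string[] {
  const media = env.navigator?.mediaDevices;
  const missing: string[] = [];
  if (typeof media?.getUserMedia !== "function") missing.push("getUserMedia");
  if (typeof media?.enumerateDevices !== "function") missing.push("enumerateDevices");
  if (typeof env.RTCPeerConnection !== "function") missing.push("RTCPeerConnection");
  return missing;
}

// Cleanup: run steps in reverse registration order and collect errors,
// so one failing step does not leave later resources unreleased.
async function runCleanup(steps: Array<() => void | Promise<void>>): Promise<unknown[]> {
  const errors: unknown[] = [];
  for (const step of steps.slice().reverse()) {
    try {
      await step();
    } catch (err) {
      errors.push(err);
    }
  }
  return errors;
}
```

Register a cleanup step as soon as each resource is acquired, for example `() => stream.getTracks().forEach((t) => t.stop())` for a `MediaStream`.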

## See Also

- [probe-sdk runbook](../../probe-sdk/RUNBOOK.md)
- [probe-sdk troubleshooting](../../probe-sdk/troubleshooting/common-issues.md)
