# QSS Monitoring

Use Quality of Service Subscription (QSS) for near real-time meeting quality monitoring.

## Overview

QSS (Quality of Service Subscription) provides near real-time quality of service (QoS) telemetry for Zoom Meetings, Webinars, and Phone. IT teams can use it to monitor network quality, diagnose issues, and track performance at scale.

## Skills Needed

- **webhooks** - Receive QSS events
- **zoom-rest-api** - QSS API endpoints

## What QSS Provides

### Quality Metrics

| Metric | Description |
|--------|-------------|
| Bitrate | Data transfer rate |
| Latency | Network delay |
| Jitter | Variation in latency between packets |
| Packet Loss | Data packets lost in transit |
| Resolution | Video resolution |
| Frame Rate | Video frames per second (FPS) |
| CPU Usage | Client CPU load |
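
QSS reports these metrics for you, but it helps to know what packet loss and jitter measure. This minimal sketch uses common definitions (loss as a percentage of packets sent, jitter as the mean absolute change between consecutive latency samples). Zoom may compute them differently; the function names and sample numbers are hypothetical.

```javascript
// Hypothetical helper: percentage of sent packets that never arrived
function packetLossPercent(sent, received) {
  if (sent === 0) return 0;
  return ((sent - received) * 100) / sent;
}

// Hypothetical helper: mean absolute difference between consecutive latency samples
// Assumption: a common simplification of jitter, not necessarily Zoom's formula
function meanJitterMs(latenciesMs) {
  if (latenciesMs.length < 2) return 0;
  let total = 0;
  for (let i = 1; i < latenciesMs.length; i++) {
    total += Math.abs(latenciesMs[i] - latenciesMs[i - 1]);
  }
  return total / (latenciesMs.length - 1);
}

console.log(packetLossPercent(200, 190)); // 5
console.log(meanJitterMs([40, 46, 42, 44])); // 4
```

A steady 200 ms latency gives zero jitter under this definition, so track latency and jitter separately.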

### Usage Metrics

| Metric | Description |
|--------|-------------|
| Device | Device type and model |
| Network | Network type and quality |
| Signaling Region | Connection region |
| Client Version | Zoom client version |
| Audio I/O | Audio input and output device info |
| Video I/O | Camera info |
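
Usage metrics work well as dimensions for slicing quality metrics. A minimal sketch, assuming each sample has been flattened into one object; the `averageBy` helper, the `network` and `packetLoss` fields, and the values are hypothetical, not the QSS schema.

```javascript
// Hypothetical helper: average one quality metric per value of a usage dimension
function averageBy(samples, dimension, metric) {
  const groups = new Map();
  for (const sample of samples) {
    const key = sample[dimension] ?? 'unknown';
    const group = groups.get(key) ?? { sum: 0, count: 0 };
    group.sum += sample[metric];
    group.count += 1;
    groups.set(key, group);
  }
  return Object.fromEntries(
    [...groups].map(([key, { sum, count }]) => [key, sum / count])
  );
}

// Assumption: made-up samples with hypothetical field names
const samples = [
  { network: 'wifi', packetLoss: 4 },
  { network: 'wifi', packetLoss: 2 },
  { network: 'wired', packetLoss: 1 }
];

console.log(averageBy(samples, 'network', 'packetLoss')); // { wifi: 3, wired: 1 }
```

Grouping by client version or signaling region instead can show whether a problem follows a release or a location.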

## Data Delivery

| Aspect | Details |
|--------|---------|
| **Frequency** | ~1 event per minute per participant |
| **Delivery** | Webhook events |
| **Retention** | 7 days via Webhook Logs API |
| **Products** | Meetings, Webinars, Phone |
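
The frequency and retention figures drive endpoint sizing and backfill planning. A rough sketch, assuming exactly one event per minute per participant spread evenly over time; the helper names and participant count are hypothetical.

```javascript
const EVENTS_PER_MINUTE = 1; // Assumption: the approximate rate treated as exact
const RETENTION_MS = 7 * 24 * 60 * 60 * 1000; // 7 days

// Hypothetical helper: average webhook requests per second
function eventsPerSecond(concurrentParticipants) {
  return (concurrentParticipants * EVENTS_PER_MINUTE) / 60;
}

// Hypothetical helper: is a missed event still inside the retention window?
function isWithinRetention(eventTimeMs, nowMs = Date.now()) {
  return nowMs - eventTimeMs <= RETENTION_MS;
}

console.log(eventsPerSecond(6000)); // 100
```

Real traffic is burstier than this average, so leave headroom, and store events yourself if you need more than 7 days of history.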

## Prerequisites

- Business or Enterprise Zoom account
- QSS add-on subscription
- Webhook endpoint configured
- Internal dashboard system (recommended)

## Setup

### 1. Enable QSS

Contact Zoom sales to add QSS to your account.

### 2. Configure Webhooks

In your app's Event Subscriptions settings, add your webhook endpoint URL and subscribe to the QSS events you need.
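
Your endpoint also has to pass URL validation and should verify that requests come from Zoom. A minimal sketch, assuming Zoom's standard webhook scheme applies to QSS: an `endpoint.url_validation` event carrying `plainToken`, and `x-zm-signature` / `x-zm-request-timestamp` headers signed with your app's secret token. The function names are hypothetical; confirm the scheme in the webhook docs.

```javascript
const { createHmac, timingSafeEqual } = require('node:crypto');

// Hex-encoded HMAC-SHA256 digest
function hmacHex(secretToken, message) {
  return createHmac('sha256', secretToken).update(message).digest('hex');
}

// Hypothetical helper: JSON body to return for an endpoint.url_validation event
function buildValidationResponse(secretToken, plainToken) {
  return { plainToken, encryptedToken: hmacHex(secretToken, plainToken) };
}

// Hypothetical helper: check the x-zm-signature header
// Assumption: signature is "v0=" + HMAC of "v0:{timestamp}:{body}"
function isValidSignature(secretToken, timestamp, rawBody, signature) {
  const digest = hmacHex(secretToken, `v0:${timestamp}:${rawBody}`);
  const expected = Buffer.from(`v0=${digest}`);
  const received = Buffer.from(signature ?? '');
  // timingSafeEqual throws on unequal lengths, so compare lengths first
  return expected.length === received.length && timingSafeEqual(expected, received);
}
```

Pass the raw request body to `isValidSignature` where possible, since re-serializing parsed JSON can change the bytes that were signed.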

### 3. Handle Events

```javascript
app.post('/webhook', (req, res) => {
  const { event, payload } = req.body;
  
  if (event.startsWith('qss.')) {
    // Process QSS data
    const { meeting_id, participant_id, metrics } = payload;
    
    // Send to your monitoring dashboard
    dashboard.ingest({
      meetingId: meeting_id,
      participantId: participant_id,
      bitrate: metrics.bitrate,
      latency: metrics.latency,
      jitter: metrics.jitter,
      packetLoss: metrics.packet_loss
    });
  }
  
  res.status(200).send();
});
```
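
The handler above calls `dashboard.ingest` once per event. At high participant counts, buffering samples and writing them in batches can reduce load on the dashboard. A minimal in-memory sketch; `createBatcher`, `writeBatch`, and the batch size are hypothetical.

```javascript
// Hypothetical helper: collect samples and hand them to writeBatch in groups
function createBatcher(writeBatch, maxSize) {
  let buffer = [];

  function flush() {
    if (buffer.length === 0) return;
    const batch = buffer;
    buffer = []; // Swap first so new samples land in a fresh buffer
    writeBatch(batch);
  }

  function add(sample) {
    buffer.push(sample);
    if (buffer.length >= maxSize) flush();
  }

  return { add, flush };
}

const batcher = createBatcher((batch) => console.log(batch.length), 2);
batcher.add({ latency: 40 });
batcher.add({ latency: 55 }); // prints 2
```

Call `flush` on a timer as well so partial batches are not held indefinitely. Buffered samples are lost if the process crashes, so use a durable queue when that matters.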

## Use Cases

| Use Case | Description |
|----------|-------------|
| **Network monitoring** | Track network quality across the organization |
| **Troubleshooting** | Diagnose call quality issues in near real time |
| **Capacity planning** | Understand bandwidth usage patterns |
| **SLA compliance** | Monitor meeting quality for SLA reporting |
| **Proactive alerts** | Alert IT when quality degrades |
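
Proactive alerts and SLA compliance can share one definition of "degraded". A minimal sketch, assuming samples shaped like the object passed to `dashboard.ingest`; the thresholds, their units, and the function names are hypothetical, not Zoom recommendations.

```javascript
// Assumption: example limits (ms, ms, percent); tune them to your own SLA
const THRESHOLDS = { latency: 150, jitter: 40, packetLoss: 2 };

function isDegraded(sample) {
  return Object.entries(THRESHOLDS).some(([metric, limit]) => sample[metric] > limit);
}

// Hypothetical helper: alert once a participant has requiredStreak bad samples in a row
function createAlerter(requiredStreak, onAlert) {
  const streaks = new Map();
  return (sample) => {
    const key = `${sample.meetingId}:${sample.participantId}`;
    if (!isDegraded(sample)) {
      streaks.delete(key); // A healthy sample resets the streak
      return;
    }
    const streak = (streaks.get(key) ?? 0) + 1;
    streaks.set(key, streak);
    if (streak === requiredStreak) onAlert(sample); // Fires once per streak
  };
}

// Hypothetical helper: percentage of samples within all thresholds
function slaPercent(samples) {
  if (samples.length === 0) return 100;
  const healthy = samples.filter((sample) => !isDegraded(sample)).length;
  return (healthy * 100) / samples.length;
}
```

At ~1 event per minute, a streak of 3 means roughly three minutes of sustained degradation, which filters out one-off spikes. A long-running service should also evict streaks when meetings end.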

## Integration

You can forward QSS data from your webhook endpoint to:
- Splunk
- Datadog
- Grafana
- Custom dashboards
- ITSM tools
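
Each integration mostly comes down to reshaping a sample into the target's format. A minimal sketch of two formatters, assuming a Splunk HTTP Event Collector and a DogStatsD agent as targets; the `zoom:qss` sourcetype, `zoom.qss.*` metric names, and function names are hypothetical.

```javascript
// Hypothetical helper: Splunk HTTP Event Collector body (time in epoch seconds)
function toSplunkEvent(sample, timeMs) {
  return JSON.stringify({ time: timeMs / 1000, sourcetype: 'zoom:qss', event: sample });
}

// Hypothetical helper: one DogStatsD gauge line per metric present in the sample
function toDogStatsdLines(sample, tags = {}) {
  const tagList = Object.entries(tags).map(([key, value]) => `${key}:${value}`);
  const suffix = tagList.length > 0 ? `|#${tagList.join(',')}` : '';
  return ['bitrate', 'latency', 'jitter', 'packetLoss']
    .filter((metric) => typeof sample[metric] === 'number')
    .map((metric) => `zoom.qss.${metric}:${sample[metric]}|g${suffix}`);
}

console.log(toDogStatsdLines({ latency: 42 }, { network: 'wifi' })[0]);
// zoom.qss.latency:42|g|#network:wifi
```

Keep meeting and participant IDs in event stores such as Splunk rather than in metric tags, where they create very high cardinality.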

## Resources

- **QSS docs**: https://developers.zoom.us/docs/api/rest/qss-api/
- **QSS API reference**: https://developers.zoom.us/docs/api/rest/reference/qss/methods/
