# Raw Recording

Access raw audio and video data from Zoom meetings and sessions for custom processing.

## Overview

Raw recording delivers uncompressed audio (PCM) and video (YUV) frames directly from the SDK, so you can build custom recorders, AI processing, and media pipelines on top of them.

## Platform Support

| Platform | Support Level | SDK |
|----------|---------------|-----|
| **Linux** | Primary | Meeting SDK, Video SDK |
| **Windows** | Primary | Meeting SDK, Video SDK |
| **macOS** | Primary | Meeting SDK, Video SDK |
| **iOS** | Light | Meeting SDK, Video SDK |
| **Android** | Light | Meeting SDK, Video SDK |
| **Web** | No native support | Use 3rd party browser recording; must call recording API for compliance notification |

## Desktop Platforms (Primary)

### Linux

```cpp
// Subscribe to raw audio
class AudioRawDataDelegate : public IZoomSDKAudioRawDataDelegate {
public:
    void onMixedAudioRawDataReceived(AudioRawData *data) override {
        // Format: 16-bit PCM, 16kHz or 32kHz, mono
        std::ofstream file("meeting.pcm", std::ios::binary | std::ios::app);
        file.write(data->GetBuffer(), data->GetBufferLen());
    }
};

// Subscribe to raw video
class VideoRawDataDelegate : public IZoomSDKRendererDelegate {
public:
    void onRawDataFrameReceived(YUVRawDataI420 *data) override {
        // Format: I420 (YUV 4:2:0) - contiguous planar data
        int width = data->GetStreamWidth();
        int height = data->GetStreamHeight();
        
        // Write raw YUV to file (can convert with ffmpeg later)
        yuvFile.write(data->GetYBuffer(), width * height);
        yuvFile.write(data->GetUBuffer(), (width/2) * (height/2));
        yuvFile.write(data->GetVBuffer(), (width/2) * (height/2));
    }
};

// Enable raw recording
auto recCtl = m_meetingService->GetMeetingRecordingController();
recCtl->StartRawRecording();

// Subscribe
GetAudioRawdataHelper()->subscribe(new AudioRawDataDelegate());
GetRawdataRendererHelper()->subscribe(userId, RAW_DATA_TYPE_VIDEO, new VideoRawDataDelegate());
```
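
A raw YUV file has no header, so it only decodes correctly if every frame has the same dimensions. The sketch below shows one way to handle a resolution change mid-stream: start a new file and record the dimensions in its name. `I420Layout`, `YuvSegmentWriter`, and the naming scheme are hypothetical helpers, not SDK types, and the sketch assumes tightly packed planes.

```cpp
#include <cassert>
#include <cstddef>
#include <fstream>
#include <string>
#include <utility>

// Hypothetical helper: I420 plane sizes in bytes.
// Assumes tightly packed rows (no stride padding).
struct I420Layout {
    std::size_t ySize;   // full-resolution luma plane
    std::size_t uvSize;  // size of each chroma plane (U and V)
};

inline I420Layout i420Layout(int width, int height) {
    assert(width > 0 && height > 0);
    const std::size_t w = width, h = height;
    // Chroma is subsampled 2x in each direction, rounding up for odd sizes
    return {w * h, ((w + 1) / 2) * ((h + 1) / 2)};
}

// Hypothetical helper: writes one file per run of same-sized frames
class YuvSegmentWriter {
public:
    explicit YuvSegmentWriter(std::string prefix) : prefix_(std::move(prefix)) {}

    void write(const char *y, const char *u, const char *v, int width, int height) {
        if (width != width_ || height != height_) openSegment(width, height);
        const I420Layout layout = i420Layout(width, height);
        out_.write(y, static_cast<std::streamsize>(layout.ySize));
        out_.write(u, static_cast<std::streamsize>(layout.uvSize));
        out_.write(v, static_cast<std::streamsize>(layout.uvSize));
    }

    const std::string &currentPath() const { return path_; }

private:
    void openSegment(int width, int height) {
        width_ = width;
        height_ = height;
        // Assumed naming scheme: <prefix>_<index>_<width>x<height>.yuv
        path_ = prefix_ + "_" + std::to_string(index_++) + "_" +
                std::to_string(width) + "x" + std::to_string(height) + ".yuv";
        out_ = std::ofstream(path_, std::ios::binary);  // closes the previous file
    }

    std::string prefix_, path_;
    std::ofstream out_;
    int width_ = 0, height_ = 0, index_ = 0;
};
```

Inside `onRawDataFrameReceived`, pass the Y, U, and V buffers plus the stream width and height to `write`. Each file name then carries the value ffmpeg needs for `-video_size`.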

**Playing/Converting Raw Files:**
```bash
# Play raw YUV video (adjust dimensions to match output)
ffplay -video_size 640x360 -pixel_format yuv420p -f rawvideo video.yuv

# Convert YUV to MP4
ffmpeg -video_size 640x360 -pixel_format yuv420p -f rawvideo -i video.yuv -c:v libx264 output.mp4

# Play raw PCM audio
ffplay -f s16le -ar 32000 -ac 1 audio.pcm

# Combine video + audio
ffmpeg -video_size 640x360 -pixel_format yuv420p -f rawvideo -i video.yuv \
       -f s16le -ar 32000 -ac 1 -i audio.pcm \
       -c:v libx264 -c:a aac -shortest output.mp4
```
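
Raw video stores no timing, so combining it with audio at the wrong frame rate makes the two drift apart. A minimal sketch for estimating the average frame rate from the two file sizes, assuming both files cover the same time span, the resolution never changes, and no audio was dropped (`estimateFps` is a hypothetical helper):

```cpp
#include <cassert>
#include <cstdint>

// Hypothetical helper: average video frame rate, using audio length as the clock.
// Assumes I420 video with even dimensions and 16-bit mono PCM audio.
inline double estimateFps(std::uint64_t videoBytes, int width, int height,
                          std::uint64_t audioBytes, int sampleRate) {
    assert(width > 0 && height > 0 && sampleRate > 0 && audioBytes > 0);
    // I420 uses 1.5 bytes per pixel: Y plus two quarter-size chroma planes
    const std::uint64_t frameBytes =
        static_cast<std::uint64_t>(width) * height * 3 / 2;
    const double frames = static_cast<double>(videoBytes / frameBytes);
    // 16-bit mono PCM uses 2 bytes per sample
    const double seconds = static_cast<double>(audioBytes) / (2.0 * sampleRate);
    return frames / seconds;
}
```

For example, 150 frames at 640x360 alongside 640,000 bytes of 32kHz audio (10 seconds) give 15 fps, which you would pass as `-framerate 15` before `-i video.yuv`. This is only an average; if frames arrive unevenly, log per-frame timestamps for tighter sync.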

### Windows

```cpp
// Same API as Linux
// Subscribe to raw data after joining meeting
auto* pRawDataHelper = GetAudioRawdataHelper();
pRawDataHelper->subscribe(new AudioRawDataDelegate());

auto* pVideoHelper = GetRawdataRendererHelper();
pVideoHelper->setRawDataResolution(ZoomSDKResolution_720P);
pVideoHelper->subscribe(userId, RAW_DATA_TYPE_VIDEO, new VideoRawDataDelegate());
```
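
At 720p, disk writes or encoding inside the delegate can keep the callback busy for a long time. One common pattern, sketched here with a hypothetical `ChunkQueue`, is to copy each buffer in the callback and process it on a worker thread. The sketch assumes that dropping data is preferable to blocking.

```cpp
#include <cassert>
#include <condition_variable>
#include <cstddef>
#include <deque>
#include <mutex>
#include <utility>
#include <vector>

// Hypothetical helper: bounded hand-off from SDK callbacks to a worker thread
class ChunkQueue {
public:
    explicit ChunkQueue(std::size_t capacity) : capacity_(capacity) {
        assert(capacity > 0);
    }

    // Called from the callback. Copies the data.
    // Returns false if the chunk was dropped.
    bool push(const char *data, std::size_t len) {
        std::vector<char> copy(data, data + len);
        {
            std::lock_guard<std::mutex> lock(mutex_);
            if (closed_ || queue_.size() >= capacity_) return false;
            queue_.push_back(std::move(copy));
        }
        ready_.notify_one();
        return true;
    }

    // Called from the worker. Blocks until a chunk is available;
    // returns false once the queue is closed and drained.
    bool pop(std::vector<char> &out) {
        std::unique_lock<std::mutex> lock(mutex_);
        ready_.wait(lock, [this] { return closed_ || !queue_.empty(); });
        if (queue_.empty()) return false;
        out = std::move(queue_.front());
        queue_.pop_front();
        return true;
    }

    // Rejects further pushes and wakes any waiting worker
    void close() {
        {
            std::lock_guard<std::mutex> lock(mutex_);
            closed_ = true;
        }
        ready_.notify_all();
    }

private:
    const std::size_t capacity_;
    std::deque<std::vector<char>> queue_;
    std::mutex mutex_;
    std::condition_variable ready_;
    bool closed_ = false;
};
```

The audio delegate would call `push(data->GetBuffer(), data->GetBufferLen())` while a worker loops on `pop` and writes to disk. Count failed pushes, since dropped audio shortens the PCM file.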

### macOS

```swift
// Get raw data controller
let rawDataCtrl = ZoomSDK.shared().getRawDataController()

// Subscribe to audio
rawDataCtrl?.subscribeAudioRawData { audioData in
    // Process PCM audio
    let buffer = audioData.getBuffer()
    let length = audioData.getBufferLen()
}

// Subscribe to video
rawDataCtrl?.subscribeVideoRawData(forUser: userId) { videoData in
    // Process YUV frames
    let width = videoData.getStreamWidth()
    let height = videoData.getStreamHeight()
}
```

## Mobile Platforms (Light)

### iOS

Raw data access on iOS is more limited than on desktop:

```swift
// Video raw data via ZoomVideoSDKVideoCanvas
let canvas = ZoomVideoSDKVideoCanvas()
canvas.delegate = self

// Implement delegate
func onRawDataFrameReceived(_ pixelBuffer: CVPixelBuffer) {
    // Process video frame
    // Note: Performance-intensive on mobile
}
```

**Limitations:**
- Higher battery consumption
- May degrade app performance
- Not recommended for long recordings
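
One way to reduce the battery and performance cost is to process only a few frames per second and skip the rest. A minimal sketch, assuming you pass a monotonic timestamp in milliseconds (`FrameThrottle` is a hypothetical helper; the same logic ports directly to Swift or Kotlin):

```cpp
#include <cassert>
#include <cstdint>

// Hypothetical helper: accepts at most maxFps frames per second
class FrameThrottle {
public:
    explicit FrameThrottle(int maxFps) {
        assert(maxFps > 0);
        // Round the interval up so the rate never exceeds maxFps
        intervalMs_ = (1000 + maxFps - 1) / maxFps;
    }

    // nowMs is assumed to come from a monotonic clock
    bool shouldProcess(std::int64_t nowMs) {
        if (started_ && nowMs - lastMs_ < intervalMs_) return false;
        started_ = true;
        lastMs_ = nowMs;
        return true;
    }

private:
    std::int64_t intervalMs_ = 0;
    std::int64_t lastMs_ = 0;
    bool started_ = false;
};
```

Call `shouldProcess` first in the frame callback and return early when it is false. This suits analysis workloads that tolerate sampled frames; it does not suit smooth video recording.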

### Android

```kotlin
// Video raw data via ZoomVideoSDKVideoCanvas
val canvas = ZoomVideoSDKVideoCanvas(context)
canvas.setDelegate(object : ZoomVideoSDKRawDataPipeDelegate {
    override fun onRawDataFrameReceived(rawData: ZoomVideoSDKVideoRawData) {
        // Process YUV frame
        // Note: Performance-intensive on mobile
    }
})
```

**Limitations:**
- Same battery and performance concerns as iOS
- Consider cloud recording instead for mobile apps
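
Storage is another reason to avoid long raw recordings on a device. A rough sketch of the uncompressed data rate, assuming I420 video, 16-bit mono PCM, and a constant frame rate (`rawBytesPerMinute` is a hypothetical helper):

```cpp
#include <cassert>
#include <cstdint>

// Hypothetical helper: bytes written per minute for one video stream plus mixed audio.
// Assumes even dimensions and a constant frame rate.
inline std::uint64_t rawBytesPerMinute(int width, int height, int fps, int sampleRate) {
    assert(width > 0 && height > 0 && fps >= 0 && sampleRate >= 0);
    // I420 uses 1.5 bytes per pixel
    const std::uint64_t frameBytes =
        static_cast<std::uint64_t>(width) * height * 3 / 2;
    const std::uint64_t videoPerSecond = frameBytes * fps;
    // 16-bit mono PCM uses 2 bytes per sample
    const std::uint64_t audioPerSecond = 2ULL * sampleRate;
    return (videoPerSecond + audioPerSecond) * 60;
}
```

At 640x360, an assumed 15 fps, and 32kHz audio, this comes to 314,880,000 bytes (about 315 MB) per minute, almost all of it video.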

## Web Platform

There is no native SDK support for raw recording on Web. For browser-based recording:

1. Use 3rd party browser recording solutions
2. **Important**: Call the recording API to trigger the "This meeting is being recorded" notification for compliance

## Common Use Cases

- Meeting bots for transcription
- Custom recording pipelines
- AI/ML processing (sentiment analysis, summarization)
- Media archival solutions
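
Transcription and archival tools often expect a self-describing audio file rather than headerless PCM. A minimal sketch that wraps 16-bit PCM in a standard 44-byte WAV header, assuming little-endian samples and less than 4 GB of data (`pcmToWav` is a hypothetical helper):

```cpp
#include <cassert>
#include <cstdint>
#include <string>

// Appends the low `bytes` bytes of value in little-endian order
inline void appendLE(std::string &out, std::uint32_t value, int bytes) {
    for (int i = 0; i < bytes; ++i)
        out.push_back(static_cast<char>((value >> (8 * i)) & 0xFF));
}

// Hypothetical helper: returns a complete WAV file image.
// Assumes pcm holds 16-bit little-endian samples.
inline std::string pcmToWav(const std::string &pcm, std::uint32_t sampleRate,
                            std::uint32_t channels) {
    assert(pcm.size() <= 0xFFFFFFFFULL - 36);  // RIFF sizes are 32-bit
    const auto dataSize = static_cast<std::uint32_t>(pcm.size());
    const std::uint32_t blockAlign = channels * 2;  // bytes per sample frame

    std::string wav = "RIFF";
    appendLE(wav, 36 + dataSize, 4);            // size of everything after this field
    wav += "WAVEfmt ";
    appendLE(wav, 16, 4);                       // fmt chunk size
    appendLE(wav, 1, 2);                        // format 1 = integer PCM
    appendLE(wav, channels, 2);
    appendLE(wav, sampleRate, 4);
    appendLE(wav, sampleRate * blockAlign, 4);  // byte rate
    appendLE(wav, blockAlign, 2);
    appendLE(wav, 16, 2);                       // bits per sample
    wav += "data";
    appendLE(wav, dataSize, 4);
    return wav + pcm;
}
```

Pass the sample rate you actually captured (16kHz or 32kHz); a wrong value changes playback speed and pitch.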

## Detailed Platform Guides

- **[Video SDK Linux Guide](../../video-sdk/linux/linux.md)** - Complete C++ implementation for headless bots
- **[Meeting SDK Linux Guide](../../meeting-sdk/linux/linux.md)** - Meeting SDK raw data capture

## Resources

- **Meeting SDK docs**: https://developers.zoom.us/docs/meeting-sdk/
- **Video SDK docs**: https://developers.zoom.us/docs/video-sdk/
