# React Native Meeting Embed

Use this flow when you need to embed Zoom meetings in a mobile app built with React Native.

## When to Use

- Your iOS/Android app already uses React Native
- You need users to join or start Zoom meetings from within your app's navigation
- You want the Zoom Meeting SDK UI through the React Native wrapper, not a custom video stack

## Skill Chain

1. **[meeting-sdk/react-native](../../meeting-sdk/react-native/SKILL.md)** for wrapper APIs and platform setup
2. **[zoom-oauth](../../oauth/SKILL.md)** for backend token handling: the SDK JWT and the Zoom Access Key (ZAK)
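
The SDK JWT half of the backend token handling can be sketched as a plain HS256 signing step on a Node.js server. This is a minimal sketch: the HS256 algorithm, the claim names (`appKey`, `iat`, `exp`, `tokenExp`), and the two-hour lifetime are assumptions to check against the Auth and Token Model reference, and `signSdkJwt` and its parameters are hypothetical names.

```typescript
import { Buffer } from "node:buffer";
import { createHmac } from "node:crypto";

// Serializes a JWT segment as JSON, then base64url-encodes it.
function encodeSegment(value: object): string {
  return Buffer.from(JSON.stringify(value)).toString("base64url");
}

// Hypothetical helper: builds an HS256-signed SDK JWT on the backend.
function signSdkJwt(
  clientId: string,
  clientSecret: string,
  nowSeconds: number,
  ttlSeconds = 7200, // assumption: two-hour lifetime
): string {
  const header = { alg: "HS256", typ: "JWT" }; // assumption: HS256
  const expiresAt = nowSeconds + ttlSeconds;
  // Assumption: these are the claim names the SDK expects.
  const payload = {
    appKey: clientId,
    iat: nowSeconds,
    exp: expiresAt,
    tokenExp: expiresAt,
  };

  // The signature covers "<header>.<payload>".
  const signingInput = `${encodeSegment(header)}.${encodeSegment(payload)}`;
  const signature = createHmac("sha256", clientSecret)
    .update(signingInput)
    .digest("base64url");
  return `${signingInput}.${signature}`;
}
```

Signing on the backend keeps the secret out of the mobile bundle; the app receives only the finished token. A caller would pass `Math.floor(Date.now() / 1000)` as `nowSeconds`.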

## Typical Flow

1. The backend issues an SDK JWT for the mobile client.
2. The app initializes the SDK with `initSDK`.
3. The app joins as an attendee with `joinMeeting`, or starts the meeting as host with `startMeeting` (requires a ZAK).
4. The app handles the meeting lifecycle and calls `cleanup` during teardown.
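
The steps above can be sketched as a small session helper that enforces the call order. The method names `initSDK`, `joinMeeting`, `startMeeting`, and `cleanup` come from this flow. The `MeetingSdk` interface, `MeetingRequest`, `fetchSdkJwt`, and `createMeetingSession` are hypothetical stand-ins, so check the wrapper skill for the full signatures.

```typescript
// Hypothetical stand-in for the wrapper.
interface MeetingSdk {
  initSDK(config: { jwtToken: string }): Promise<boolean>;
  joinMeeting(params: { userName: string; meetingNumber: string; password?: string }): Promise<number>;
  startMeeting(params: { userName: string; meetingNumber: string; zoomAccessToken: string }): Promise<number>;
  cleanup(): void;
}

// Hypothetical request type: only the host variant carries a ZAK.
type MeetingRequest =
  | { role: "attendee"; userName: string; meetingNumber: string; password?: string }
  | { role: "host"; userName: string; meetingNumber: string; zak: string };

// Hypothetical helper; fetchSdkJwt is assumed to call your backend.
function createMeetingSession(sdk: MeetingSdk, fetchSdkJwt: () => Promise<string>) {
  let initialized = false;

  return {
    async enter(request: MeetingRequest): Promise<void> {
      // Steps 1 and 2: fetch the SDK JWT and initialize, unless already initialized.
      if (!initialized) {
        const jwtToken = await fetchSdkJwt();
        await sdk.initSDK({ jwtToken });
        initialized = true;
      }

      // Step 3: hosts start with a ZAK, attendees join.
      const { userName, meetingNumber } = request;
      if (request.role === "host") {
        await sdk.startMeeting({ userName, meetingNumber, zoomAccessToken: request.zak });
      } else {
        await sdk.joinMeeting({ userName, meetingNumber, password: request.password });
      }
    },

    // Step 4: release the SDK; does nothing if it is not initialized.
    teardown(): void {
      if (!initialized) return;
      initialized = false;
      sdk.cleanup();
    },
  };
}
```

The discriminated union turns a host request without a ZAK into a compile-time error. `teardown` is separate from `enter`, so a `useEffect` cleanup function is one reasonable place to call it.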

## References

- [Meeting SDK React Native Skill](../../meeting-sdk/react-native/SKILL.md)
- [Auth and Token Model](../../meeting-sdk/react-native/concepts/auth-and-token-model.md)
- [Join Meeting Pattern](../../meeting-sdk/react-native/examples/join-meeting-pattern.md)
