# React Native Video Sessions

Use this flow to build custom mobile video session products in React Native.

## When to Use

- You need a fully custom UX (not the Zoom Meeting UI).
- You are building iOS or Android apps with `@zoom/react-native-videosdk`.
- You need features exposed through SDK helpers, such as chat, sharing, recording, or transcription.

## Skill Chain

1. [video-sdk/react-native](../../video-sdk/react-native/SKILL.md)
2. [zoom-oauth](../../oauth/SKILL.md)

## Typical Flow

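1. The backend signs a short-lived Video SDK JWT and returns it to the app.
2. The app initializes the SDK provider and registers event listeners.
3. The app joins the session with a config that includes the JWT.
4. The app calls helper APIs and updates UI state from SDK events.
5. The app leaves the session and cleans up listeners and other resources.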
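
Step 1 can be sketched as a small Node.js backend function that signs an HS256 JWT. The claim names (`app_key`, `tpc`, `role_type`, `version`), the role values, the two-hour default lifetime, and the 30-second clock-skew margin are assumptions to check against the current Video SDK authorization docs. `signVideoSdkJwt` and its input fields are hypothetical names.

```typescript
import { Buffer } from "node:buffer";
import { createHmac } from "node:crypto";

// Hypothetical input shape for this sketch.
interface TokenInput {
  sdkKey: string;
  sdkSecret: string; // Stays on the backend; never ship it in the app.
  sessionName: string;
  role: 0 | 1; // Assumption: 0 = participant, 1 = host.
  ttlSeconds?: number;
  nowSeconds?: number; // Optional clock override, useful in tests.
}

// Serializes a value to JSON and encodes it as unpadded base64url.
function encodeSegment(value: object): string {
  return Buffer.from(JSON.stringify(value)).toString("base64url");
}

// Hypothetical helper: returns a compact "header.payload.signature" JWT.
function signVideoSdkJwt(input: TokenInput): string {
  const now = input.nowSeconds ?? Math.floor(Date.now() / 1000);
  const iat = now - 30; // Assumption: backdate slightly to tolerate clock skew.
  const exp = iat + (input.ttlSeconds ?? 2 * 60 * 60); // Assumption: 2 h default.

  const header = { alg: "HS256", typ: "JWT" };
  // Assumption: claim names; verify them against the Video SDK auth docs.
  const payload = {
    app_key: input.sdkKey,
    tpc: input.sessionName,
    role_type: input.role,
    version: 1,
    iat,
    exp,
  };

  const signingInput = `${encodeSegment(header)}.${encodeSegment(payload)}`;
  const signature = createHmac("sha256", input.sdkSecret)
    .update(signingInput)
    .digest("base64url");
  return `${signingInput}.${signature}`;
}
```

Serve this from an authenticated endpoint and choose the role on the server, so a client cannot request host privileges for itself.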
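
The app-side ordering in steps 2 through 5 can be sketched as follows: subscribe before joining, derive UI state from events, and remove listeners on every exit path. This is a minimal sketch against a hypothetical `SessionClient` adapter, not the `@zoom/react-native-videosdk` API. The event names, config fields, `reduceSession`, and `startSession` are all assumptions to map onto the real SDK calls; provider setup and helper calls are omitted.

```typescript
// Hypothetical events; map these to the SDK's real event types.
type SessionEvent =
  | { type: "joined" }
  | { type: "userJoined"; userId: string }
  | { type: "userLeft"; userId: string }
  | { type: "left" };

// Hypothetical adapter around the SDK; not the library's actual API.
interface SessionClient {
  subscribe(listener: (event: SessionEvent) => void): () => void;
  join(config: { sessionName: string; userName: string; token: string }): Promise<void>;
  leave(): Promise<void>;
}

interface SessionState {
  status: "idle" | "inSession";
  participants: string[];
}

const initialState: SessionState = { status: "idle", participants: [] };

// Pure reducer: computes the next UI state from one event.
function reduceSession(state: SessionState, event: SessionEvent): SessionState {
  switch (event.type) {
    case "joined":
      return { ...state, status: "inSession" };
    case "userJoined":
      // Ignore duplicate join events for the same user.
      return state.participants.includes(event.userId)
        ? state
        : { ...state, participants: [...state.participants, event.userId] };
    case "userLeft":
      return { ...state, participants: state.participants.filter((id) => id !== event.userId) };
    case "left":
      return initialState;
  }
}

// Hypothetical helper: joins a session and returns a cleanup function.
async function startSession(
  client: SessionClient,
  fetchToken: (sessionName: string) => Promise<string>, // Calls your backend.
  sessionName: string,
  userName: string,
  onState: (state: SessionState) => void,
): Promise<() => Promise<void>> {
  let state = initialState;
  // Subscribe first so events emitted during join are not missed.
  const unsubscribe = client.subscribe((event) => {
    state = reduceSession(state, event);
    onState(state);
  });

  try {
    const token = await fetchToken(sessionName);
    await client.join({ sessionName, userName, token });
  } catch (error) {
    unsubscribe(); // Do not leak the listener when the join fails.
    throw error;
  }

  return async () => {
    try {
      await client.leave();
    } finally {
      unsubscribe();
      onState(initialState); // Reset the UI even if no "left" event arrived.
    }
  };
}
```

In a component, `onState` would typically be a React state setter, and the returned function would run when the user leaves or the screen unmounts.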

## References

- [React Native Video SDK Skill](../../video-sdk/react-native/SKILL.md)
- [Lifecycle Workflow](../../video-sdk/react-native/concepts/lifecycle-workflow.md)
- [Session Join Pattern](../../video-sdk/react-native/examples/session-join-pattern.md)
