# Real-Time Media Streams

Access live audio, video, transcripts, chat, and screen share from Zoom meetings via WebSocket.

## Overview

Zoom RTMS (Realtime Media Streams) delivers live meeting media over WebSocket for real-time AI processing, transcription, analysis, and recording, **without meeting bots**.

> **See the comprehensive RTMS skill**: [rtms/SKILL.md](../../rtms/SKILL.md)

## Skills Needed

- **[zoom-rtms](../../rtms/SKILL.md)** - Primary (comprehensive documentation)
- **webhooks** - Receive RTMS start/stop events

## Two Approaches

| Approach | Best For | Documentation |
|----------|----------|---------------|
| **SDK** (`@zoom/rtms`) | Most use cases | [SDK Quickstart](../../rtms/examples/sdk-quickstart.md) |
| **Manual WebSocket** | Full protocol control | [Manual WebSocket](../../rtms/examples/manual-websocket.md) |

## How It Works

```
RTMS Flow:
1. Meeting starts with RTMS enabled
        ↓
2. Webhook: meeting.rtms_started
        ↓
3. Connect to Signaling WebSocket
        ↓
4. Connect to Media WebSocket
        ↓
5. Receive live audio/video/transcript/chat/share
```
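
Steps 3 to 5 can be sketched as a pure function that maps each incoming message to the next action. This is a minimal sketch: the numeric `msg_type` values and the `status_code` and `media_server.server_urls.all` fields come from the Manual WebSocket guide, and `nextAction` is this example's own helper.

```javascript
// msg_type values from the Manual WebSocket guide.
const MSG = {
  SIGNALING_HAND_SHAKE_RESP: 2,
  DATA_HAND_SHAKE_RESP: 4,
  CLIENT_READY_ACK: 7,
  KEEP_ALIVE_REQ: 12,
  KEEP_ALIVE_RESP: 13
};

// Hypothetical helper: `socket` is 'signaling' or 'media'.
function nextAction(socket, msg, streamId) {
  // Answer keep-alives on the socket that received them.
  if (msg.msg_type === MSG.KEEP_ALIVE_REQ) {
    const body = { msg_type: MSG.KEEP_ALIVE_RESP, timestamp: msg.timestamp };
    return { action: 'send', socket, body };
  }

  // Step 3 finished: the signaling response names the media server.
  if (socket === 'signaling' && msg.msg_type === MSG.SIGNALING_HAND_SHAKE_RESP) {
    if (msg.status_code !== 0) return { action: 'abort', status: msg.status_code };
    return { action: 'connectMedia', url: msg.media_server.server_urls.all };
  }

  // Step 4 finished: tell the signaling socket the client is ready.
  if (socket === 'media' && msg.msg_type === MSG.DATA_HAND_SHAKE_RESP) {
    if (msg.status_code !== 0) return { action: 'abort', status: msg.status_code };
    const body = { msg_type: MSG.CLIENT_READY_ACK, rtms_stream_id: streamId };
    return { action: 'send', socket: 'signaling', body };
  }

  // Step 5: any other media-socket message is handed to the application.
  if (socket === 'media') return { action: 'deliver', msg };
  return { action: 'ignore' };
}
```

Keeping the decisions separate from the sockets lets you unit-test the flow without a live meeting.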

## Media Types

| Type | Format | Use Case |
|------|--------|----------|
| Audio | PCM 16-bit | Transcription, analysis |
| Video | H.264 | Visual AI, recording |
| Transcript | JSON | Real-time captions |
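
The audio format determines buffer sizes and how bytes map to samples. The sketch below assumes the 16 kHz, mono, little-endian, base64-encoded audio used in this guide's audio example; `chunkDurationMs` and `decodePcm16` are hypothetical helper names.

```javascript
// Assumed stream settings: 16 kHz, mono, 16-bit little-endian PCM.
const SAMPLE_RATE = 16000;
const CHANNELS = 1;
const BYTES_PER_SAMPLE = 2;
const BYTES_PER_SECOND = SAMPLE_RATE * CHANNELS * BYTES_PER_SAMPLE; // 32000

// Hypothetical helper: playback time covered by a chunk of raw PCM.
function chunkDurationMs(byteLength) {
  return (byteLength * 1000) / BYTES_PER_SECOND;
}

// Hypothetical helper: base64 PCM to floats in the range [-1, 1).
function decodePcm16(base64) {
  const buf = Buffer.from(base64, 'base64');
  const samples = new Float32Array(Math.floor(buf.length / BYTES_PER_SAMPLE));
  for (let i = 0; i < samples.length; i++) {
    samples[i] = buf.readInt16LE(i * BYTES_PER_SAMPLE) / 32768;
  }
  return samples;
}

console.log(chunkDurationMs(640)); // 20
```

At these settings, one hour of raw audio is 32,000 × 3,600 bytes, about 115 MB.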

## Prerequisites

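- RTMS enabled on your Zoom app
- Publicly reachable webhook endpoint subscribed to RTMS events such as `meeting.rtms_started`
- WebSocket client (the examples use the `ws` package for Node.js)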
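
The webhook endpoint should confirm that requests come from Zoom before it opens any connection. This minimal sketch assumes Zoom's HMAC-SHA256 webhook scheme (the `endpoint.url_validation` challenge plus the `x-zm-signature` and `x-zm-request-timestamp` headers); check these details against the webhook docs. The function names are hypothetical.

```javascript
const crypto = require('crypto');

function hmacHex(secret, message) {
  return crypto.createHmac('sha256', secret).update(message).digest('hex');
}

// Assumed response body for the endpoint.url_validation challenge.
function answerUrlValidation(secretToken, plainToken) {
  return { plainToken, encryptedToken: hmacHex(secretToken, plainToken) };
}

// Assumed format: header = "v0=" + HMAC("v0:{timestamp}:{raw body}").
function isValidSignature(secretToken, timestamp, rawBody, header) {
  const digest = hmacHex(secretToken, `v0:${timestamp}:${rawBody}`);
  const expected = Buffer.from(`v0=${digest}`);
  const received = Buffer.from(String(header ?? ''));
  // timingSafeEqual throws on unequal lengths, so compare lengths first.
  return expected.length === received.length &&
    crypto.timingSafeEqual(expected, received);
}
```

Pass the raw request body where possible, since re-serializing parsed JSON can change the bytes and break the comparison.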

## Quick Start

```javascript
// Handle RTMS webhook
app.post('/webhook', (req, res) => {
  if (req.body.event === 'meeting.rtms_started') {
    const { server_urls, signature } = req.body.payload;
    
    // Connect to RTMS
    const ws = new WebSocket(server_urls);
    ws.on('message', (data) => {
      // Process live media
    });
  }
  res.status(200).send();
});
```
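
A webhook can be delivered more than once, and each stream also needs cleanup when it stops. One way to handle both is to track connections per stream. In this sketch the `meeting.rtms_stopped` event name and the `rtms_stream_id` field are assumptions, and `createStreamRegistry` and `openConnection` are hypothetical names.

```javascript
// Hypothetical registry: `openConnection(payload)` returns an object with close().
function createStreamRegistry(openConnection) {
  const active = new Map();

  return function handleEvent({ event, payload }) {
    // Assumed field name, falling back to stream_id.
    const id = payload?.rtms_stream_id ?? payload?.stream_id;

    if (event === 'meeting.rtms_started') {
      if (active.has(id)) return 'duplicate'; // Already connected
      active.set(id, openConnection(payload));
      return 'started';
    }

    // Assumed event name for the stop notification.
    if (event === 'meeting.rtms_stopped') {
      const connection = active.get(id);
      if (!connection) return 'unknown';
      connection.close();
      active.delete(id);
      return 'stopped';
    }

    return 'ignored';
  };
}
```

Call the returned function with `req.body` inside the webhook route. The map lives in process memory, so multiple server instances would need a shared store instead.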

## Common Tasks

### Connecting to RTMS WebSocket

```javascript
const WebSocket = require('ws');
const crypto = require('crypto');

// Webhook handler receives RTMS connection info
app.post('/webhook', (req, res) => {
  const { event, payload } = req.body;
  
  if (event === 'meeting.rtms_started') {
    const { server_urls, stream_id, signature } = payload;
    
    // Connect to RTMS WebSocket
    connectToRTMS(server_urls[0], stream_id, signature);
  }
  
  res.status(200).send();
});

function connectToRTMS(url, streamId, signature) {
  const ws = new WebSocket(url);
  
  ws.on('open', () => {
    // Authenticate
    ws.send(JSON.stringify({
      type: 'auth',
      stream_id: streamId,
      signature: signature
    }));
  });
  
  ws.on('message', (data) => {
    const message = JSON.parse(data);
    handleRTMSMessage(message);
  });
  
  ws.on('error', (err) => {
    console.error('RTMS error:', err);
    // Implement reconnection logic
  });
}
```
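
If the webhook payload does not include a `signature`, the app has to derive it from its own credentials. This sketch assumes an HMAC-SHA256 over `clientId,meetingUuid,streamId` keyed with the client secret; that format, the handshake field names, and both function names are assumptions to verify against the Manual WebSocket guide.

```javascript
const crypto = require('crypto');

// Assumed format: hex HMAC-SHA256 of "clientId,meetingUuid,streamId".
function generateSignature(clientId, clientSecret, meetingUuid, streamId) {
  return crypto
    .createHmac('sha256', clientSecret)
    .update(`${clientId},${meetingUuid},${streamId}`)
    .digest('hex');
}

// Assumed shape of the first message sent on the signaling socket.
function buildSignalingHandshake({ clientId, clientSecret }, meetingUuid, streamId) {
  return {
    msg_type: 1,
    protocol_version: 1,
    meeting_uuid: meetingUuid,
    rtms_stream_id: streamId,
    signature: generateSignature(clientId, clientSecret, meetingUuid, streamId)
  };
}
```

Send the result with `ws.send(JSON.stringify(...))` in the `open` handler, and load the client secret from the environment rather than source code.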

### Processing Audio Streams

```javascript
// Route each parsed message to its media handler (simplified message shape)
function handleRTMSMessage(message) {
  switch (message.type) {
    case 'audio':
      processAudio(message);
      break;
    case 'video':
      processVideo(message);
      break;
    case 'transcript':
      processTranscript(message);
      break;
    default:
      // Chat, screen share, and control messages are not handled here
      break;
  }
}

function processAudio(message) {
  // Audio format: PCM 16-bit, 16 kHz, mono, base64-encoded in message.data
  const audioBuffer = Buffer.from(message.data, 'base64');
  
  // transcriptionService is a placeholder for your speech-to-text client
  // (e.g., OpenAI Whisper, Deepgram)
  transcriptionService.processChunk(audioBuffer, {
    sampleRate: 16000,
    channels: 1,
    format: 'pcm_s16le'
  });
}
```
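
File-based transcription APIs usually expect a container format rather than raw PCM chunks. The sketch below, assuming 16 kHz mono 16-bit input, collects chunks and wraps them in a standard 44-byte WAV header; `pcmToWav` and `createWavBatcher` are hypothetical helpers.

```javascript
// Hypothetical helper: prepend a PCM WAV header to raw 16-bit samples.
function pcmToWav(pcm, sampleRate = 16000, channels = 1) {
  const blockAlign = channels * 2; // Bytes per sample frame
  const header = Buffer.alloc(44);
  header.write('RIFF', 0, 'ascii');
  header.writeUInt32LE(36 + pcm.length, 4); // File size minus 8 bytes
  header.write('WAVE', 8, 'ascii');
  header.write('fmt ', 12, 'ascii');
  header.writeUInt32LE(16, 16); // fmt chunk size
  header.writeUInt16LE(1, 20); // Format 1 = uncompressed PCM
  header.writeUInt16LE(channels, 22);
  header.writeUInt32LE(sampleRate, 24);
  header.writeUInt32LE(sampleRate * blockAlign, 28); // Byte rate
  header.writeUInt16LE(blockAlign, 32);
  header.writeUInt16LE(16, 34); // Bits per sample
  header.write('data', 36, 'ascii');
  header.writeUInt32LE(pcm.length, 40);
  return Buffer.concat([header, pcm]);
}

// Hypothetical helper: emit a WAV once at least `seconds` of audio is buffered.
function createWavBatcher(seconds, onWav) {
  const targetBytes = seconds * 16000 * 2; // Assumes 16 kHz mono 16-bit
  let chunks = [];
  let size = 0;

  function flush() {
    if (size === 0) return;
    onWav(pcmToWav(Buffer.concat(chunks)));
    chunks = [];
    size = 0;
  }

  function push(chunk) {
    chunks.push(chunk);
    size += chunk.length;
    if (size >= targetBytes) flush();
  }

  return { push, flush };
}
```

Call `push(audioBuffer)` from `processAudio` and `flush()` when the stream ends. Longer batches give the model more context at the cost of latency.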

### Handling Video Frames

```javascript
// h264Decoder and aiProcessor are placeholders for your own components
function processVideo(message) {
  // Video format: H.264, base64-encoded in message.data
  const videoFrame = Buffer.from(message.data, 'base64');
  
  // Decode the H.264 data (requires ffmpeg or similar)
  const decodedFrame = h264Decoder.decode(videoFrame);
  
  // A decoder may produce no picture yet (e.g., before the first keyframe)
  if (!decodedFrame) return;
  
  // Process for AI (face detection, emotion analysis, etc.)
  aiProcessor.analyzeFrame(decodedFrame, {
    width: message.width,
    height: message.height,
    timestamp: message.timestamp
  });
}
```

### Real-Time Transcription Integration

```javascript
// Using Zoom's built-in transcript stream
function processTranscript(message) {
  const { text, speaker_id, timestamp, is_final } = message;
  
  if (is_final) {
    // Final transcript segment
    saveTranscript({
      speaker: speaker_id,
      text: text,
      timestamp: timestamp
    });
    
    // Optionally analyze with AI
    analyzeWithAI(text);
  } else {
    // Partial transcript - update UI in real-time
    updateLiveCaption(text);
  }
}

// Integration with external AI for summarization
async function analyzeWithAI(transcript) {
  const response = await openai.chat.completions.create({
    model: 'gpt-4',
    messages: [{
      role: 'system',
      content: 'Extract action items from this meeting segment.'
    }, {
      role: 'user',
      content: transcript
    }]
  });
  
  return response.choices[0].message.content;
}
```
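
Calling the model once per final segment produces many requests with little context each. A possible alternative, sketched here with the same message fields, is to group final segments first; `createTranscriptBatcher` and the character threshold are illustrative assumptions.

```javascript
// Hypothetical helper: group final segments until `minChars` is reached.
function createTranscriptBatcher(minChars, onBatch) {
  let lines = [];

  function flush() {
    if (lines.length === 0) return;
    const batch = lines.join('\n');
    lines = [];
    onBatch(batch);
  }

  function add({ text, speaker_id, is_final }) {
    if (!is_final) return; // Partial segments are only useful for captions
    lines.push(`${speaker_id}: ${text}`);
    if (lines.join('\n').length >= minChars) flush();
  }

  return { add, flush };
}
```

Pass a callback that calls `analyzeWithAI` and handles its errors, and call `flush()` when the meeting ends. The speaker prefixes help the model attribute action items.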

### Error Handling & Reconnection

```javascript
class RTMSClient {
  constructor(config) {
    this.config = config;
    this.reconnectAttempts = 0;
    this.maxReconnectAttempts = 5;
  }
  
  connect() {
    this.ws = new WebSocket(this.config.url);
    
    this.ws.on('close', () => {
      if (this.reconnectAttempts < this.maxReconnectAttempts) {
        const delay = Math.pow(2, this.reconnectAttempts) * 1000;
        setTimeout(() => this.connect(), delay);
        this.reconnectAttempts++;
      }
    });
    
    this.ws.on('open', () => {
      this.reconnectAttempts = 0;
      this.authenticate();
    });
  }
}
```
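
The client above waits 1, 2, 4, 8, and 16 seconds (31 seconds in total) before giving up. If many streams drop at once, they all retry at the same moments. A minimal sketch of a different technique, capped backoff with full jitter, spreads the retries out; `backoffDelay` and its defaults are assumptions.

```javascript
// Hypothetical helper: random delay in [0, min(maxMs, baseMs * 2^attempt)).
function backoffDelay(attempt, { baseMs = 1000, maxMs = 30000, random = Math.random } = {}) {
  const ceiling = Math.min(maxMs, baseMs * 2 ** attempt);
  return Math.floor(random() * ceiling);
}

// Injecting `random` makes the result deterministic for tests.
console.log(backoffDelay(3, { random: () => 0.5 })); // 4000
```

To use it, set `delay` in the `close` handler to `backoffDelay(this.reconnectAttempts)`.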

## Resources

- **RTMS docs**: https://developers.zoom.us/docs/rtms/
- **RTMS Quick Start**: https://developers.zoom.us/docs/rtms/getting-started/
