# Recording Download Pipeline

Automatically download Zoom Meeting cloud recordings to your own storage (S3, GCS, Azure Blob, etc.) using webhooks and REST API.

> **Note:** This is NOT Video SDK BYOS (Bring Your Own Storage). Video SDK BYOS saves recordings **directly** to S3 without downloading through Zoom servers. See `zoom-video-sdk` for true BYOS.

## Overview

Set up automated pipelines to download Zoom Meeting cloud recordings to your own storage infrastructure for compliance, cost management, or integration with existing media workflows.

## Skills Needed

- **webhooks** - Receive recording events
- **zoom-rest-api** - Download recordings

## Architecture

```
Recording Download Pipeline:
┌─────────────┐     ┌─────────────┐     ┌─────────────┐
│    Zoom     │────▶│  Webhook    │────▶│   Your      │
│   Cloud     │     │  Handler    │     │   Storage   │
│  Recording  │     │             │     │  (S3, GCS)  │
└─────────────┘     └─────────────┘     └─────────────┘
```

## Prerequisites

- Cloud recording enabled
- Webhook endpoint subscribed to the `recording.completed` event
- Storage bucket (S3, GCS, Azure, etc.)
- `recording:read` scope (plus `recording:write` if you also delete recordings from the Zoom cloud)

## Workflow

1. Meeting ends, cloud recording completes
2. Receive `recording.completed` webhook
3. Download recording via API
4. Upload to your storage
5. (Optional) Delete from Zoom cloud

## Common Tasks

### S3 Upload Integration

```javascript
const crypto = require('crypto');
const { Transform, pipeline } = require('stream');

const { S3Client, PutObjectCommand } = require('@aws-sdk/client-s3');
const { Upload } = require('@aws-sdk/lib-storage');
const axios = require('axios');

const s3 = new S3Client({ region: 'us-east-1' });

// Handle recording.completed webhook
app.post('/webhook', async (req, res) => {
  const { event, payload } = req.body;
  
  if (event === 'recording.completed') {
    const { uuid, recording_files, host_email, topic } = payload.object;
    
    // Process each recording file
    for (const file of recording_files) {
      await uploadToS3(file, uuid, topic);
    }
    
    // Optionally delete from Zoom after successful upload
    // await deleteZoomRecording(uuid);
  }
  
  res.status(200).send();
});

async function uploadToS3(file, meetingUuid, topic) {
  // Download from Zoom
  const response = await axios({
    method: 'GET',
    url: file.download_url,
    headers: { 'Authorization': `Bearer ${accessToken}` },
    responseType: 'stream'
  });
  
  // Sanitize topic for filename
  const safeTopic = topic.replace(/[^a-zA-Z0-9]/g, '_').substring(0, 50);
  const key = `recordings/${meetingUuid}/${safeTopic}_${file.file_type}.${file.file_extension}`;
  
  // Upload to S3 using multipart upload for large files
  const upload = new Upload({
    client: s3,
    params: {
      Bucket: 'your-recordings-bucket',
      Key: key,
      Body: response.data,
      ContentType: getContentType(file.file_extension),
      Metadata: {
        'meeting-uuid': meetingUuid,
        'file-type': file.file_type,
        'recording-start': file.recording_start
      }
    }
  });
  
  await upload.done();
  return `s3://your-recordings-bucket/${key}`;
}
```

### GCS Upload Integration

```javascript
const { Storage } = require('@google-cloud/storage');
// GCS client and handle to the bucket that receives the recordings
const GCS_BUCKET_NAME = 'your-recordings-bucket';
const storage = new Storage();
const bucket = storage.bucket(GCS_BUCKET_NAME);

async function uploadToGCS(file, meetingUuid, topic) {
  const response = await axios({
    method: 'GET',
    url: file.download_url,
    headers: { 'Authorization': `Bearer ${accessToken}` },
    responseType: 'stream'
  });
  
  const safeTopic = topic.replace(/[^a-zA-Z0-9]/g, '_').substring(0, 50);
  const filePath = `recordings/${meetingUuid}/${safeTopic}_${file.file_type}.${file.file_extension}`;
  
  const gcsFile = bucket.file(filePath);
  
  return new Promise((resolve, reject) => {
    const writeStream = gcsFile.createWriteStream({
      metadata: {
        contentType: getContentType(file.file_extension),
        metadata: {
          meetingUuid: meetingUuid,
          fileType: file.file_type
        }
      },
      resumable: true  // Important for large files
    });
    
    response.data.pipe(writeStream)
      .on('finish', () => resolve(`gs://your-recordings-bucket/${filePath}`))
      .on('error', reject);
  });
}
```

### Handling Large Files

```javascript
/**
 * Open a streaming download (avoids buffering the whole file in memory) and log progress.
 *
 * @param {string} downloadUrl - URL to fetch with the access token.
 * @param {*} destination - Currently unused; the caller consumes the returned stream.
 * @returns {Promise<import('stream').Readable>} Stream of the downloaded bytes.
 */
async function streamDownload(downloadUrl, destination) {
  const response = await axios({
    method: 'GET',
    url: downloadUrl,
    headers: { 'Authorization': `Bearer ${accessToken}` },
    responseType: 'stream',
    maxContentLength: Infinity,  // Allow large files
    maxBodyLength: Infinity
  });
  
  // NaN when the content-length header is missing
  const totalSize = parseInt(response.headers['content-length'], 10);
  let downloadedSize = 0;
  
  // Count bytes in a Transform: a 'data' listener would start the flow immediately
  // and drop any chunks emitted before the caller begins reading
  const progressStream = new Transform({
    transform(chunk, encoding, callback) {
      downloadedSize += chunk.length;
      if (totalSize > 0) {
        const progress = ((downloadedSize / totalSize) * 100).toFixed(2);
        console.log(`Download progress: ${progress}%`);
      } else {
        console.log(`Download progress: ${downloadedSize} bytes`);
      }
      callback(null, chunk);
    }
  });
  
  // pipeline() destroys progressStream on a download error, so the caller sees it too
  pipeline(response.data, progressStream, (error) => {
    if (error) console.error(`Download failed: ${error.message}`);
  });
  
  return progressStream;
}

/**
 * Upload a very large file to S3 in parts, logging progress.
 *
 * @param {import('stream').Readable} stream - Data to upload.
 * @param {string} key - Destination object key.
 * @param {string} [bucketName='your-bucket'] - Destination bucket.
 * @returns {Promise<void>} Resolves once the upload completes.
 */
async function chunkedUploadToS3(stream, key, bucketName = 'your-bucket') {
  const upload = new Upload({
    client: s3,
    params: {
      Bucket: bucketName,
      Key: key,
      Body: stream
    },
    queueSize: 4,              // Concurrent part uploads
    partSize: 10 * 1024 * 1024 // 10MB parts
  });
  
  upload.on('httpUploadProgress', (progress) => {
    // total can be undefined when the body's size is not known up front
    console.log(`Upload progress: ${progress.loaded}/${progress.total ?? 'unknown'}`);
  });
  
  await upload.done();
}
```

### Retry Logic for Failed Downloads

```javascript
const retry = require('async-retry');

/**
 * Run uploadToS3 with retries: give up on 404, refresh the token on 401, retry anything else.
 *
 * @param {object} file - Recording file entry to transfer.
 * @param {string} meetingUuid - Meeting UUID forwarded to uploadToS3.
 * @param {string} [topic='recording'] - Meeting topic forwarded to uploadToS3.
 * @returns {Promise<string>} The value returned by uploadToS3.
 */
async function downloadWithRetry(file, meetingUuid, topic = 'recording') {
  return await retry(
    async (bail, attemptNumber) => {
      console.log(`Attempt ${attemptNumber} for ${file.file_type}`);
      
      try {
        // uploadToS3 builds the file name from topic, so it must be forwarded
        return await uploadToS3(file, meetingUuid, topic);
      } catch (error) {
        // Don't retry on permanent errors
        if (error.response?.status === 404) {
          bail(new Error('Recording not found'));
          return;
        }
        if (error.response?.status === 401) {
          // Refresh token and retry
          await refreshAccessToken();
        }
        throw error;  // Retry
      }
    },
    {
      retries: 3,
      factor: 2,
      minTimeout: 1000,
      maxTimeout: 10000,
      onRetry: (error, attempt) => {
        console.log(`Retry attempt ${attempt}: ${error.message}`);
      }
    }
  );
}

// Queue system for processing
const Queue = require('bull');
const redisUrl = process.env.REDIS_URL || 'redis://YOUR_REDIS_HOST:6379';
const recordingQueue = new Queue('recording-uploads', redisUrl);

// Worker: each job carries one recording file to transfer
recordingQueue.process(async ({ data }) =>
  downloadWithRetry(data.file, data.meetingUuid, data.topic)
);

/**
 * Check that a webhook request was signed with this app's secret token.
 * Reads the token from ZOOM_WEBHOOK_SECRET_TOKEN and rejects the request if it is unset.
 *
 * @param {object} req - Request with `headers` and a JSON-parsed `body`.
 * @returns {boolean} true when the x-zm-signature header matches the computed HMAC.
 */
function isValidZoomSignature(req) {
  const secret = process.env.ZOOM_WEBHOOK_SECRET_TOKEN;
  const timestamp = req.headers['x-zm-request-timestamp'];
  const signature = req.headers['x-zm-signature'];
  if (!secret || !timestamp || !signature) return false;

  const message = `v0:${timestamp}:${JSON.stringify(req.body)}`;
  const digest = crypto.createHmac('sha256', secret).update(message).digest('hex');
  const expected = Buffer.from(`v0=${digest}`);
  const received = Buffer.from(signature);

  // timingSafeEqual throws on length mismatch, so compare lengths first
  return expected.length === received.length && crypto.timingSafeEqual(expected, received);
}

// Add one job (with retry) per recording file
app.post('/webhook', async (req, res) => {
  // Queued download URLs are later fetched with our access token, so never trust unsigned requests
  if (!isValidZoomSignature(req)) {
    return res.status(401).send();
  }

  const { event, payload } = req.body;

  // Answer Zoom's endpoint URL validation challenge
  if (event === 'endpoint.url_validation') {
    const encryptedToken = crypto
      .createHmac('sha256', process.env.ZOOM_WEBHOOK_SECRET_TOKEN)
      .update(payload.plainToken)
      .digest('hex');
    return res.status(200).json({ plainToken: payload.plainToken, encryptedToken });
  }

  if (event === 'recording.completed') {
    try {
      const { uuid, recording_files, topic } = payload.object;

      for (const file of recording_files) {
        await recordingQueue.add(
          { file, meetingUuid: uuid, topic },
          { attempts: 3, backoff: { type: 'exponential', delay: 5000 }}
        );
      }
    } catch (error) {
      // Report the failure instead of leaving the request without a response
      console.error('Failed to enqueue recording:', error);
      return res.status(500).send();
    }
  }
  res.status(200).send();
});
```

### Recording Lifecycle Management

```javascript
// Delete from Zoom after successful upload
async function deleteZoomRecording(meetingUuid) {
  // Double-encode UUID if it contains / or //
  const encodedUuid = encodeURIComponent(encodeURIComponent(meetingUuid));
  
  await axios.delete(
    `https://api.zoom.us/v2/meetings/${encodedUuid}/recordings`,
    {
      params: { action: 'trash' },  // Move to trash (recoverable for 30 days)
      // params: { action: 'delete' }, // Permanent delete
      headers: { 'Authorization': `Bearer ${accessToken}` }
    }
  );
}

// Track what's been archived
const db = require('./db');

/**
 * Upsert a record noting that a meeting was archived and is not yet deleted from Zoom.
 *
 * @param {string} meetingUuid - UUID of the archived meeting.
 * @param {string} s3Path - Location of the archived copy.
 * @returns {Promise<void>}
 */
async function markAsArchived(meetingUuid, s3Path) {
  const { recordings } = db;
  const archivedAt = new Date();
  const row = { meeting_uuid: meetingUuid, s3_path: s3Path, archived_at: archivedAt, deleted_from_zoom: false };

  await recordings.upsert(row);
}

/**
 * Remove recordings from Zoom once they have been archived longer than the retention period.
 * Every candidate is attempted even if an earlier one fails.
 *
 * @param {number} [retentionDays=7] - Minimum age of the archive record, in days.
 * @returns {Promise<void>}
 * @throws The first error encountered, after all candidates have been attempted.
 */
async function cleanupOldRecordings(retentionDays = 7) {
  const cutoff = new Date(Date.now() - retentionDays * 24 * 60 * 60 * 1000);
  const archivedRecordings = await db.recordings.findAll({
    where: {
      archived_at: { $lt: cutoff },
      deleted_from_zoom: false
    }
  });
  
  const failures = [];
  
  for (const recording of archivedRecordings) {
    try {
      try {
        await deleteZoomRecording(recording.meeting_uuid);
      } catch (error) {
        // Treat 404 as already gone so the record is not retried on every run
        if (error.response?.status !== 404) throw error;
      }
      await db.recordings.update(
        { deleted_from_zoom: true },
        { where: { meeting_uuid: recording.meeting_uuid }}
      );
    } catch (error) {
      console.error(`Cleanup failed for ${recording.meeting_uuid}: ${error.message}`);
      failures.push(error);
    }
  }
  
  if (failures.length > 0) throw failures[0];
}
```

## Resources

- **Recordings API**: https://developers.zoom.us/docs/api/rest/reference/zoom-api/methods/#tag/Cloud-Recording
- **AWS S3 SDK**: https://docs.aws.amazon.com/sdk-for-javascript/v3/developer-guide/
- **Google Cloud Storage**: https://cloud.google.com/storage/docs/reference/libraries
