# Recording & Transcription

Download cloud recordings and access transcripts from Zoom meetings.

## Overview

Access Zoom's cloud recordings and automated transcripts via webhooks and REST API for archival, compliance, or further processing.

For deterministic archival pipelines, keep REST API + webhooks as the primary route.
For AI-agent retrieval of summaries/transcripts through tool discovery, use `zoom-mcp`.

## Skills Needed

- **zoom-webhooks** - Receive recording.completed events (pipeline mode)
- **zoom-rest-api** - Download recordings and transcripts (pipeline mode)
- **zoom-mcp** - AI-driven transcript/summary retrieval (agent mode)

## Flow

```
Recording Flow:
1. Meeting ends
        ↓
2. Cloud recording processes
        ↓
3. Webhook: recording.completed
        ↓
4. API: Download recording files
        ↓
5. API: Get transcript (if enabled)
```

```
MCP Agent Flow:
1. Agent invokes search tool
        ↓
2. MCP: search meetings / recordings by context
        ↓
3. MCP: retrieve transcript-capable recording details
        ↓
4. Agent fetches transcript file or uses returned summary context
```

## Prerequisites

- Cloud recording enabled on account
- `recording:read` scope
- Webhook endpoint for `recording.completed`

## Quick Start

```javascript
// Handle recording.completed webhook: acknowledge, then request each recording file.
// NOTE(review): verify the webhook signature before trusting the payload; the
// bearer token is sent to whatever download_url the request body contains.
app.post('/webhook', async (req, res) => {
  const { event, payload } = req.body;

  // Acknowledge first so slow downloads cannot delay the webhook response
  res.status(200).send();

  if (event !== 'recording.completed') return;

  for (const file of payload?.object?.recording_files ?? []) {
    try {
      // Download recording
      const response = await fetch(file.download_url, {
        headers: { 'Authorization': `Bearer ${token}` }
      });

      // fetch resolves on HTTP error statuses, so check explicitly
      if (!response.ok) {
        throw new Error(`Download failed with HTTP ${response.status}`);
      }

      // Persist response.body here (disk, object storage, ...)
    } catch (err) {
      // The 200 is already sent: log and continue with the remaining files
      console.error(`Failed to download ${file.file_type} recording file`, err);
    }
  }
});
```

## Common Tasks

### Downloading Video Recordings

```javascript
const axios = require('axios');
const fs = require('fs');

// Handle recording.completed webhook: acknowledge, then download every MP4 file.
// NOTE(review): verify the webhook signature before acting on the payload.
app.post('/webhook', async (req, res) => {
  const { event, payload } = req.body;

  // Acknowledge first so large video downloads cannot delay the response
  res.status(200).send();

  if (event !== 'recording.completed') return;

  const { uuid, recording_files = [] } = payload?.object ?? {};
  const videoFiles = recording_files.filter((file) => file.file_type === 'MP4');

  for (const file of videoFiles) {
    try {
      await downloadRecording(file, uuid);
    } catch (err) {
      // The 200 is already sent: log and continue with the remaining files
      console.error(`Failed to download MP4 for meeting ${uuid}`, err);
    }
  }
});

async function downloadRecording(file, meetingUuid) {
  // Download URL requires authentication
  const downloadUrl = file.download_url;
  
  const response = await axios({
    method: 'GET',
    url: downloadUrl,
    headers: {
      'Authorization': `Bearer ${accessToken}`
    },
    responseType: 'stream'
  });
  
  // Save to file
  const writer = fs.createWriteStream(`recordings/${meetingUuid}.mp4`);
  response.data.pipe(writer);
  
  return new Promise((resolve, reject) => {
    writer.on('finish', resolve);
    writer.on('error', reject);
  });
}
```

### Getting Audio-Only Files

```javascript
// Recording files include multiple formats
const audioFormats = ['M4A'];
const videoFormats = ['MP4'];
const transcriptFormats = ['TRANSCRIPT', 'VTT'];

app.post('/webhook', async (req, res) => {
  const { recording_files } = req.body.payload.object;
  
  for (const file of recording_files) {
    switch (file.file_type) {
      case 'M4A':
        // Audio-only recording
        await saveFile(file, 'audio');
        break;
      case 'MP4':
        // Video recording (includes audio)
        await saveFile(file, 'video');
        break;
      case 'TRANSCRIPT':
        // JSON transcript
        await saveFile(file, 'transcript');
        break;
      case 'VTT':
        // WebVTT caption file
        await saveFile(file, 'captions');
        break;
    }
  }
});
```

### Accessing VTT Transcripts

```javascript
// VTT file comes with recording.completed webhook
async function downloadTranscript(file, meetingUuid) {
  const response = await axios.get(file.download_url, {
    headers: { 'Authorization': `Bearer ${accessToken}` }
  });
  
  // Parse VTT format
  const vttContent = response.data;
  const parsed = parseVTT(vttContent);
  
  return parsed;
}

// Simple VTT parser.
// vttContent: VTT text with LF, CRLF, or CR line endings
// Returns an array of { start, end, text }; multi-line cue text is joined
// with single spaces. Lines outside a cue (header, identifiers) are ignored.
function parseVTT(vttContent) {
  const cues = [];
  let currentCue = null;

  // Finish the cue in progress, if any
  const flushCue = () => {
    if (!currentCue) return;
    cues.push({ ...currentCue, text: currentCue.text.trimEnd() });
    currentCue = null;
  };

  for (const line of vttContent.split(/\r\n|\r|\n/)) {
    if (line.includes('-->')) {
      flushCue();
      const [start, rest] = line.split('-->');
      // Keep only the timestamp; cue settings may follow it on the same line
      const [end] = rest.trim().split(/\s+/);
      currentCue = { start: start.trim(), end, text: '' };
    } else if (!line.trim()) {
      flushCue();
    } else if (currentCue) {
      currentCue.text += `${line} `;
    }
  }

  // The file may end without a trailing blank line
  flushCue();

  return cues;
}
```

### Getting Transcript via API

```javascript
// Alternative: Get transcript via REST API
async function getTranscriptFromAPI(meetingUuid) {
  // Double-encode UUID if it contains '/' or '//'
  const encodedUuid = encodeURIComponent(encodeURIComponent(meetingUuid));
  
  const response = await axios.get(
    `https://api.zoom.us/v2/meetings/${encodedUuid}/recordings`,
    {
      headers: { 'Authorization': `Bearer ${accessToken}` }
    }
  );
  
  const transcriptFile = response.data.recording_files.find(
    f => f.file_type === 'TRANSCRIPT'
  );
  
  if (transcriptFile) {
    return await downloadTranscript(transcriptFile, meetingUuid);
  }
}
```

### Handling Recording Expiration

```javascript
// Recordings auto-delete based on account settings (30-120 days)
// Download and archive before expiration

// Option 1: Download immediately on webhook
app.post('/webhook', async (req, res) => {
  if (req.body.event === 'recording.completed') {
    await archiveRecording(req.body.payload);
  }
});

// Option 2: Batch download via scheduled job
// Lists every page of recordings from the last 7 days and archives the
// meetings that isArchived does not report as done. Listing failures reject;
// per-meeting archive failures are logged and skipped.
async function downloadPendingRecordings() {
  // List recordings from last 7 days (UTC dates, YYYY-MM-DD)
  const toDateString = (ms) => new Date(ms).toISOString().split('T')[0];
  const now = Date.now();
  const from = toDateString(now - 7 * 24 * 60 * 60 * 1000);
  const to = toDateString(now);

  // Collect all pages before archiving so slow downloads do not sit between
  // page requests
  const meetings = [];
  let nextPageToken = '';
  do {
    const url = new URL('https://api.zoom.us/v2/users/me/recordings');
    url.searchParams.set('from', from);
    url.searchParams.set('to', to);
    if (nextPageToken) {
      url.searchParams.set('next_page_token', nextPageToken);
    }

    const response = await axios.get(url.toString(), {
      headers: { 'Authorization': `Bearer ${accessToken}` }
    });

    meetings.push(...response.data.meetings);
    nextPageToken = response.data.next_page_token;
  } while (nextPageToken);

  for (const meeting of meetings) {
    if (isArchived(meeting.uuid)) continue;

    try {
      await archiveRecording(meeting);
    } catch (err) {
      // One failed meeting should not stop the rest of the batch
      console.error(`Failed to archive meeting ${meeting.uuid}`, err);
    }
  }
}

// Run daily at 00:00, logging failures so a rejected run is not lost
cron.schedule('0 0 * * *', async () => {
  try {
    await downloadPendingRecordings();
  } catch (err) {
    console.error('Daily recording download failed', err);
  }
});
```

### Upload to Cloud Storage (S3/GCS)

```javascript
const { S3Client, PutObjectCommand } = require('@aws-sdk/client-s3');
const { Upload } = require('@aws-sdk/lib-storage');

// Upload a stream to the zoom-recordings bucket.
// stream: request body to upload
// key: object key; its extension (case-insensitive) selects the ContentType
// Returns the s3:// URI of the uploaded object.
async function uploadToS3(stream, key) {
  // Recordings are not all video, so the MIME type follows the extension
  const contentTypes = new Map([
    ['mp4', 'video/mp4'],
    ['m4a', 'audio/mp4'],
    ['vtt', 'text/vtt'],
    ['txt', 'text/plain'],
    ['json', 'application/json']
  ]);
  const extension = key.split('.').pop().toLowerCase();

  const s3 = new S3Client({ region: 'us-east-1' });

  const upload = new Upload({
    client: s3,
    params: {
      Bucket: 'zoom-recordings',
      Key: key,
      Body: stream,
      ContentType: contentTypes.get(extension) ?? 'application/octet-stream'
    }
  });

  await upload.done();
  return `s3://zoom-recordings/${key}`;
}

// Stream directly from Zoom to S3
async function archiveToS3(file, meetingUuid) {
  const response = await axios({
    method: 'GET',
    url: file.download_url,
    headers: { 'Authorization': `Bearer ${accessToken}` },
    responseType: 'stream'
  });
  
  const key = `recordings/${meetingUuid}/${file.file_type.toLowerCase()}.${file.file_extension}`;
  return await uploadToS3(response.data, key);
}
```

## File Types Reference

| File Type | Extension | Description |
|-----------|-----------|-------------|
| MP4 | .mp4 | Video recording (active speaker or gallery) |
| M4A | .m4a | Audio-only recording |
| CHAT | .txt | Chat messages |
| TRANSCRIPT | .json | JSON transcript with timestamps |
| VTT | .vtt | WebVTT captions file |
| TIMELINE | .json | Meeting timeline events |

## Resources

- **Recordings API**: https://developers.zoom.us/docs/api/rest/reference/zoom-api/methods/#tag/Cloud-Recording
- **Recording Webhooks**: https://developers.zoom.us/docs/api/rest/reference/zoom-api/events/#recording-completed
