# Retrieve Meeting Details and Subscribe to Events

This guide covers five ways to retrieve meeting details and subscribe to events in Zoom. "Subscribe to events" means different things depending on how the events are delivered, and each meaning requires a different combination of skills.

## Overview

When someone says "retrieve meeting details and subscribe to events," they could mean:

| Pattern | Event Type | Skills | When to Use |
|---------|------------|--------|-------------|
| **Pattern 1** | Server-side webhooks (HTTP) | zoom-rest-api → webhooks | Account-level event monitoring, backend processing |
| **Pattern 2** | Server-side WebSockets (WS) | zoom-rest-api → zoom-websockets | Low-latency events, no exposed endpoint |
| **Pattern 3** | Client-side SDK events | zoom-rest-api → zoom-meeting-sdk | In-meeting participant events, real-time UI updates |
| **Pattern 4** | Real-time media events | zoom-rest-api → rtms | Bot-based transcription, recording, AI analysis |
| **Pattern 5** | Reports API (polling) | zoom-rest-api only | Historical data, batch processing |

## Critical Distinction: Event Subscription Scope

**Important**: Most Zoom event subscriptions are **account-level**, not meeting-specific:

| Subscription Type | Scope | Filtering |
|-------------------|-------|-----------|
| **Webhooks** | Account-level | Filter events by meeting ID in handler |
| **WebSockets** | Account-level | Filter events by meeting ID in handler |
| **Meeting SDK** | Meeting-specific | Only events for joined meeting |
| **RTMS** | Meeting-specific | Only events/media for specific meeting |
| **Reports API** | Account-level | Query by meeting ID |

**You cannot dynamically subscribe to webhooks/WebSockets for a single meeting**. These are configured at app creation time in the Marketplace portal and receive events for ALL meetings in the account. Your code filters events by meeting ID.
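
A minimal sketch of that filtering step. It assumes events have the `payload.object.id` shape used throughout this guide and that an ID may arrive as either a number or a string, so both sides are normalized before comparing. `createMeetingFilter` is a hypothetical helper, not part of any Zoom SDK.

```javascript
// Hypothetical helper: remembers which meeting IDs this service cares about
function createMeetingFilter() {
  const tracked = new Set();

  return {
    track: (id) => tracked.add(String(id)),
    untrack: (id) => tracked.delete(String(id)),
    shouldProcess(event) {
      // Assumption: the meeting ID lives at payload.object.id
      const id = event?.payload?.object?.id;
      // Check for null first: String(undefined) is the truthy string "undefined"
      return id != null && tracked.has(String(id));
    }
  };
}

const filter = createMeetingFilter();
filter.track(123456789);

console.log(filter.shouldProcess({ payload: { object: { id: '123456789' } } })); // true
console.log(filter.shouldProcess({ payload: { object: { id: '987654321' } } })); // false
```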

---

## Pattern 1: REST API + Webhooks (Server-Side HTTP Events)

**When to use:**
- Backend processing of meeting lifecycle events
- Attendance tracking, post-meeting workflows
- Recording download automation
- Standard event-driven architectures

**Skills needed:** `zoom-rest-api` → `webhooks`

### Flow Diagram

```
┌────────────────────────────────────────────────────────────────┐
│ SETUP PHASE (One-time in Marketplace Portal):                  │
│                                                                 │
│ 1. Configure Event Subscriptions                               │
│    └── Subscribe to: meeting.started, meeting.ended, etc.      │
│    └── Provide webhook endpoint URL                            │
│    └── Get webhook secret token                                │
└────────────────────────────────────────────────────────────────┘
                             │
                             ▼
┌────────────────────────────────────────────────────────────────┐
│ RUNTIME PHASE:                                                  │
│                                                                 │
│ Step 1: GET /meetings/{meetingId} (zoom-rest-api)              │
│         └── Get meeting details (topic, join_url, host, etc.)  │
│                                                                 │
│ Step 2: Store meeting ID for filtering                         │
│         └── Your backend remembers which meetings to track     │
│                                                                 │
│ Step 3: POST /webhooks/zoom (webhooks)                         │
│         └── Zoom sends events for ALL meetings                 │
│         └── Filter by meeting ID in your handler               │
│         └── Process: started, ended, participant events        │
└────────────────────────────────────────────────────────────────┘
```

### Complete Implementation

```javascript
const express = require('express');
const axios = require('axios');
const crypto = require('crypto');

const app = express();
app.use(express.json());

// Track which meetings we care about (use Redis/DB in production)
const trackedMeetings = new Set();

// ============================================
// STEP 1: Retrieve Meeting Details (zoom-rest-api)
// ============================================

async function getAccessToken() {
  const credentials = Buffer.from(
    `${process.env.ZOOM_CLIENT_ID}:${process.env.ZOOM_CLIENT_SECRET}`
  ).toString('base64');
  
  const response = await axios.post(
    `https://zoom.us/oauth/token?grant_type=account_credentials&account_id=${process.env.ZOOM_ACCOUNT_ID}`,
    null,
    { headers: { 'Authorization': `Basic ${credentials}` } }
  );
  
  return response.data.access_token;
}

async function getMeetingDetails(meetingId) {
  const token = await getAccessToken();
  
  const response = await axios.get(
    `https://api.zoom.us/v2/meetings/${meetingId}`,
    { headers: { 'Authorization': `Bearer ${token}` } }
  );
  
  return response.data;
}

// API: Fetch meeting and start tracking it
app.get('/api/meetings/:meetingId', async (req, res) => {
  try {
    const { meetingId } = req.params;
    
    // Get meeting details
    const meeting = await getMeetingDetails(meetingId);
    
    // Add to tracked set (events for this meeting will be processed)
    trackedMeetings.add(String(meeting.id));
    
    console.log(`✅ Now tracking meeting: ${meeting.topic} (${meeting.id})`);
    
    res.json({
      success: true,
      meeting: {
        id: meeting.id,
        topic: meeting.topic,
        start_time: meeting.start_time,
        join_url: meeting.join_url
      },
      message: 'Meeting tracked. Webhook events will be processed for this meeting.'
    });
  } catch (error) {
    res.status(error.response?.status || 500).json({
      success: false,
      error: error.message
    });
  }
});

// ============================================
// STEP 2: Handle Webhook Events (webhooks)
// ============================================

function verifyWebhookSignature(req) {
  const signature = req.headers['x-zm-signature'];
  const timestamp = req.headers['x-zm-request-timestamp'];
  const payload = `v0:${timestamp}:${JSON.stringify(req.body)}`;
  
  const expectedSignature = `v0=${crypto
    .createHmac('sha256', process.env.ZOOM_WEBHOOK_SECRET)
    .update(payload)
    .digest('hex')}`;
  
  return signature === expectedSignature;
}

app.post('/webhooks/zoom', async (req, res) => {
  // Handle URL validation challenge
  if (req.body.event === 'endpoint.url_validation') {
    const hash = crypto
      .createHmac('sha256', process.env.ZOOM_WEBHOOK_SECRET)
      .update(req.body.payload.plainToken)
      .digest('hex');
    
    return res.json({
      plainToken: req.body.payload.plainToken,
      encryptedToken: hash
    });
  }
  
  // Verify signature
  if (!verifyWebhookSignature(req)) {
    console.error('❌ Invalid webhook signature');
    return res.status(401).send('Invalid signature');
  }
  
  const { event, payload } = req.body;
  const meetingId = String(payload.object.id);
  
  // CRITICAL: Filter events - only process tracked meetings
  if (!trackedMeetings.has(meetingId)) {
    console.log(`⏭️  Ignoring event for untracked meeting ${meetingId}`);
    return res.status(200).send();
  }
  
  // Process events for tracked meetings
  console.log(`📩 Event: ${event} for meeting ${meetingId}`);
  
  switch (event) {
    case 'meeting.started':
      console.log(`✅ Meeting started: ${payload.object.topic}`);
      // Handle meeting start
      break;
      
    case 'meeting.ended':
      console.log(`🏁 Meeting ended: ${payload.object.topic}`);
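      // Handle meeting end, then stop tracking. Events that arrive after this
      // point (including later occurrences of a recurring meeting) are ignored.
      trackedMeetings.delete(meetingId);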
      break;
      
    case 'meeting.participant_joined':
      console.log(`👋 ${payload.object.participant.user_name} joined`);
      // Track attendance
      break;
      
    case 'meeting.participant_left':
      console.log(`👋 ${payload.object.participant.user_name} left`);
      // Update attendance
      break;
  }
  
  res.status(200).send();
});

app.listen(3000, () => {
  console.log('Server running on port 3000');
  console.log('');
  console.log('Endpoints:');
  console.log('  GET  /api/meetings/:id  - Fetch & track meeting');
  console.log('  POST /webhooks/zoom     - Webhook receiver');
});
```
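
The handler above rebuilds the signed message with `JSON.stringify(req.body)`, which only matches if re-serialization reproduces the bytes that were sent. One way to avoid that dependency is to sign the raw request body and also reject stale timestamps. This sketch assumes the timestamp header is in Unix seconds; the 5-minute window and the name `isValidZoomRequest` are illustrative choices.

```javascript
const crypto = require('crypto');

// Assumption: 5 minutes is an acceptable replay window for your service
const MAX_AGE_SECONDS = 300;

// Hypothetical helper: verifies a webhook from its raw (unparsed) body
function isValidZoomRequest(rawBody, timestamp, signature, secret,
                            nowSeconds = Math.floor(Date.now() / 1000)) {
  if (!timestamp || !signature) return false;

  // Assumption: timestamp is in Unix seconds. A NaN age also fails this check.
  const age = Math.abs(nowSeconds - Number(timestamp));
  if (!(age <= MAX_AGE_SECONDS)) return false;

  const digest = crypto
    .createHmac('sha256', secret)
    .update(`v0:${timestamp}:${rawBody}`)
    .digest('hex');

  const expected = Buffer.from(`v0=${digest}`);
  const received = Buffer.from(signature);
  return received.length === expected.length &&
    crypto.timingSafeEqual(received, expected);
}
```

In Express, the raw body can be captured with `express.json({ verify: (req, res, buf) => { req.rawBody = buf.toString('utf8'); } })` and passed in as `rawBody`.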

**See also**: [meeting-details-with-events.md](meeting-details-with-events.md) for expanded webhook implementation.
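
The `getMeetingDetails` function requests a new access token on every call. A small cache can reuse the token until shortly before it expires. This sketch assumes the token response includes the standard OAuth `access_token` and `expires_in` (seconds) fields; `createTokenCache` and the 60-second safety margin are illustrative.

```javascript
// Hypothetical helper: wraps a function resolving to { access_token, expires_in }
function createTokenCache(fetchToken, now = Date.now) {
  let token = null;
  let expiresAt = 0;
  let pending = null;

  return async function getToken() {
    if (token && now() < expiresAt) return token;

    // Share one in-flight request between concurrent callers
    if (!pending) {
      pending = fetchToken()
        .then(({ access_token, expires_in }) => {
          token = access_token;
          // Assumption: refresh 60 seconds early to absorb clock skew
          expiresAt = now() + (expires_in - 60) * 1000;
          return token;
        })
        .finally(() => { pending = null; });
    }
    return pending;
  };
}
```

To use it, pass a variant of `getAccessToken` that returns the whole `response.data` object instead of only the token string.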

---

## Pattern 2: REST API + WebSockets (Server-Side Low-Latency Events)

**When to use:**
- Lower latency than webhooks required
- Security-sensitive industries (no exposed endpoint)
- Bidirectional communication needed
- Real-time dashboards, live monitoring

**Skills needed:** `zoom-rest-api` → `zoom-websockets`

### Flow Diagram

```
┌────────────────────────────────────────────────────────────────┐
│ SETUP PHASE (One-time in Marketplace Portal):                  │
│                                                                 │
│ 1. Create Server-to-Server OAuth app                           │
│ 2. Configure WebSocket Event Subscription                      │
│    └── Subscribe to: meeting.started, meeting.ended, etc.      │
│    └── Get subscription ID                                     │
└────────────────────────────────────────────────────────────────┘
                             │
                             ▼
┌────────────────────────────────────────────────────────────────┐
│ RUNTIME PHASE:                                                  │
│                                                                 │
│ Step 1: GET /meetings/{meetingId} (zoom-rest-api)              │
│         └── Get meeting details                                │
│                                                                 │
│ Step 2: Connect to WebSocket (zoom-websockets)                 │
│         └── wss://ws.zoom.us/ws?subscriptionId=...             │
│         └── Authenticate with S2S OAuth access token           │
│                                                                 │
│ Step 3: Receive events via WebSocket                           │
│         └── Filter by meeting ID in message handler            │
│         └── Lower latency than webhooks                        │
└────────────────────────────────────────────────────────────────┘
```

### Complete Implementation

```javascript
const axios = require('axios');
const WebSocket = require('ws');

// Track which meetings we care about
const trackedMeetings = new Set();
let ws = null;

// ============================================
// STEP 1: Retrieve Meeting Details (zoom-rest-api)
// ============================================

async function getAccessToken() {
  const credentials = Buffer.from(
    `${process.env.ZOOM_CLIENT_ID}:${process.env.ZOOM_CLIENT_SECRET}`
  ).toString('base64');
  
  const response = await axios.post(
    'https://zoom.us/oauth/token',
    new URLSearchParams({
      grant_type: 'account_credentials',
      account_id: process.env.ZOOM_ACCOUNT_ID
    }),
    {
      headers: {
        'Authorization': `Basic ${credentials}`,
        'Content-Type': 'application/x-www-form-urlencoded'
      }
    }
  );
  
  return response.data.access_token;
}

async function getMeetingDetails(meetingId) {
  const token = await getAccessToken();
  
  const response = await axios.get(
    `https://api.zoom.us/v2/meetings/${meetingId}`,
    { headers: { 'Authorization': `Bearer ${token}` } }
  );
  
  return response.data;
}

// ============================================
// STEP 2: Connect to WebSocket (zoom-websockets)
// ============================================

async function connectWebSocket() {
  const accessToken = await getAccessToken();
  const subscriptionId = process.env.ZOOM_WEBSOCKET_SUBSCRIPTION_ID;
  
  const wsUrl = `wss://ws.zoom.us/ws?subscriptionId=${subscriptionId}&access_token=${accessToken}`;
  
  ws = new WebSocket(wsUrl);
  
  ws.on('open', () => {
    console.log('✅ WebSocket connection established');
  });
  
  ws.on('message', (data) => {
    const event = JSON.parse(data);
    handleWebSocketEvent(event);
  });
  
  ws.on('close', () => {
    console.log('❌ WebSocket connection closed. Reconnecting...');
    setTimeout(connectWebSocket, 5000);
  });
  
  ws.on('error', (error) => {
    console.error('WebSocket error:', error);
  });
}

// ============================================
// STEP 3: Handle WebSocket Events
// ============================================

function handleWebSocketEvent(event) {
  const { event: eventType, payload } = event;
  const meetingId = String(payload?.object?.id);
  
  // CRITICAL: Filter events - only process tracked meetings
  if (!meetingId || !trackedMeetings.has(meetingId)) {
    return;
  }
  
  console.log(`📩 WebSocket Event: ${eventType} for meeting ${meetingId}`);
  
  switch (eventType) {
    case 'meeting.started':
      console.log(`✅ Meeting started: ${payload.object.topic}`);
      break;
      
    case 'meeting.ended':
      console.log(`🏁 Meeting ended: ${payload.object.topic}`);
      trackedMeetings.delete(meetingId);
      break;
      
    case 'meeting.participant_joined':
      console.log(`👋 ${payload.object.participant.user_name} joined`);
      break;
      
    case 'meeting.participant_left':
      console.log(`👋 ${payload.object.participant.user_name} left`);
      break;
  }
}

// ============================================
// USAGE: Track Meeting and Receive Events
// ============================================

async function trackMeeting(meetingId) {
  // Get meeting details
  const meeting = await getMeetingDetails(meetingId);
  
  // Add to tracked set
  trackedMeetings.add(String(meeting.id));
  
  console.log(`✅ Now tracking meeting: ${meeting.topic} (${meeting.id})`);
  console.log(`   Events will arrive via WebSocket connection`);
  
  return meeting;
}

// Initialize WebSocket connection
connectWebSocket();

// Track specific meetings
trackMeeting('123456789').catch(console.error);
trackMeeting('987654321').catch(console.error);
```
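
The client above reconnects after a fixed 5 seconds. A common alternative is exponential backoff with full jitter, which spreads out retries when many clients drop at once. This is a general technique rather than a Zoom requirement; `reconnectDelay` and its default values are assumptions.

```javascript
// Hypothetical helper: random delay in [0, min(maxMs, baseMs * 2^attempt))
// Assumption: 1s base and 60s cap suit your service
function reconnectDelay(attempt, { baseMs = 1000, maxMs = 60000, random = Math.random } = {}) {
  const ceiling = Math.min(maxMs, baseMs * 2 ** attempt);
  return Math.floor(random() * ceiling);
}

// With the random source pinned to 0.5, the delay is half of the ceiling
const half = { random: () => 0.5 };
console.log(reconnectDelay(0, half));  // 500
console.log(reconnectDelay(3, half));  // 4000
console.log(reconnectDelay(10, half)); // 30000
```

Increment `attempt` on each failed connection and reset it to 0 in the `open` handler.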

**Comparison with Webhooks:**

| Aspect | WebSockets | Webhooks |
|--------|------------|----------|
| **Latency** | Lower (persistent connection) | Higher (new HTTP request per event) |
| **Setup** | More complex (S2S OAuth required) | Simpler (just endpoint URL) |
| **Security** | No exposed endpoint | Requires public endpoint + signature verification |
| **Best for** | Real-time dashboards, high-frequency events | Standard backend processing |

---

## Pattern 3: REST API + Meeting SDK Events (Client-Side In-Meeting)

**When to use:**
- Building custom meeting UI with real-time updates
- In-meeting participant tracking
- User joins meeting from your web app
- Real-time UI state updates (active speaker, video on/off, etc.)

**Skills needed:** `zoom-rest-api` → `zoom-meeting-sdk`

### Flow Diagram

```
┌────────────────────────────────────────────────────────────────┐
│ RUNTIME PHASE (User-initiated):                                │
│                                                                 │
│ Step 1: GET /meetings/{meetingId} (zoom-rest-api)              │
│         └── Get meeting number, password                       │
│         └── Generate SDK signature (JWT)                       │
│                                                                 │
│ Step 2: ZoomMtg.init() + join() (zoom-meeting-sdk)             │
│         └── User joins meeting in browser                      │
│         └── Receive ZoomMtg instance for event listeners       │
│                                                                 │
│ Step 3: ZoomMtg.inMeetingServiceListener() (zoom-meeting-sdk)  │
│         └── Listen to: onUserJoin, onUserLeave, etc.           │
│         └── Events ONLY for this specific meeting              │
│         └── Real-time UI updates                               │
└────────────────────────────────────────────────────────────────┘
```

### Complete Implementation

**Backend: Generate Signature**

```javascript
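const express = require('express');
const axios = require('axios');
const KJUR = require('jsrsasign');

const app = express();

// Server-to-Server OAuth token (same as Pattern 1)
async function getAccessToken() {
  const credentials = Buffer.from(
    `${process.env.ZOOM_CLIENT_ID}:${process.env.ZOOM_CLIENT_SECRET}`
  ).toString('base64');
  
  const response = await axios.post(
    `https://zoom.us/oauth/token?grant_type=account_credentials&account_id=${process.env.ZOOM_ACCOUNT_ID}`,
    null,
    { headers: { 'Authorization': `Basic ${credentials}` } }
  );
  
  return response.data.access_token;
}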

// Step 1: Get meeting details
async function getMeetingDetails(meetingId) {
  const token = await getAccessToken();
  
  const response = await axios.get(
    `https://api.zoom.us/v2/meetings/${meetingId}`,
    { headers: { 'Authorization': `Bearer ${token}` } }
  );
  
  return {
    id: response.data.id,
    password: response.data.password,
    topic: response.data.topic,
    join_url: response.data.join_url
  };
}

// Generate Meeting SDK signature
function generateSignature(meetingNumber, role) {
  const iat = Math.floor(Date.now() / 1000) - 30;
  const exp = iat + 60 * 60 * 2; // 2 hours
  
  const header = { alg: 'HS256', typ: 'JWT' };
  const payload = {
    sdkKey: process.env.ZOOM_SDK_KEY,
    mn: String(meetingNumber).replace(/\D/g, ''),
    role: parseInt(role, 10), // 0 = participant, 1 = host
    iat,
    exp,
    tokenExp: exp
  };
  
  return KJUR.jws.JWS.sign(
    'HS256',
    JSON.stringify(header),
    JSON.stringify(payload),
    process.env.ZOOM_SDK_SECRET
  );
}

// API endpoint: Get meeting details + signature
app.get('/api/meetings/:meetingId/join', async (req, res) => {
  try {
    const { meetingId } = req.params;
    const { role = 0 } = req.query;
    
    // Get meeting details from Zoom API
    const meeting = await getMeetingDetails(meetingId);
    
    // Generate signature for SDK
    const signature = generateSignature(meeting.id, role);
    
    res.json({
      meetingNumber: meeting.id,
      password: meeting.password,
      signature: signature,
      sdkKey: process.env.ZOOM_SDK_KEY,
      topic: meeting.topic
    });
  } catch (error) {
    res.status(error.response?.status || 500).json({
      error: error.message
    });
  }
});
```
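
The SDK signature is an HS256 JWT: a base64url header and payload joined by a dot, followed by an HMAC of that string. This sketch builds one with Node's built-in `crypto` module in place of `jsrsasign` and decodes it again, which can help when debugging join failures. The helper names and sample values are hypothetical.

```javascript
const crypto = require('crypto');

const encodeSegment = (value) => Buffer.from(JSON.stringify(value)).toString('base64url');

// Hypothetical helper: header.payload.signature
function signHs256(payload, secret) {
  const signingInput = `${encodeSegment({ alg: 'HS256', typ: 'JWT' })}.${encodeSegment(payload)}`;
  const signature = crypto.createHmac('sha256', secret).update(signingInput).digest('base64url');
  return `${signingInput}.${signature}`;
}

// Hypothetical helper: reads the claims WITHOUT verifying the signature
function decodePayload(jwt) {
  return JSON.parse(Buffer.from(jwt.split('.')[1], 'base64url').toString('utf8'));
}

// Assumption: placeholder key, secret, and timestamps
const sampleJwt = signHs256(
  { sdkKey: 'demo-key', mn: '123456789', role: 0, iat: 1000, exp: 8200, tokenExp: 8200 },
  'demo-secret'
);
console.log(decodePayload(sampleJwt).mn); // 123456789
```

The payload is encoded, not encrypted, so anyone holding the signature can read the claims; only the secret must stay on the backend.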

**Frontend: Join Meeting and Listen to Events**

```javascript
import { ZoomMtg } from '@zoom/meetingsdk';

// Step 1: Get meeting details + signature from backend
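async function getMeetingCredentials(meetingId) {
  const response = await fetch(`/api/meetings/${meetingId}/join`);
  // fetch() does not reject on HTTP error statuses, so check explicitly
  if (!response.ok) {
    throw new Error(`Backend returned ${response.status}`);
  }
  return response.json();
}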

// Step 2: Initialize Meeting SDK
async function joinMeeting(meetingId, userName) {
  try {
    // Get meeting details from backend (includes REST API call)
    const credentials = await getMeetingCredentials(meetingId);
    
    // Preload SDK
    ZoomMtg.preLoadWasm();
    ZoomMtg.prepareWebSDK();
    
    // Initialize SDK
    ZoomMtg.init({
      leaveUrl: window.location.origin,
      patchJsMedia: true,
      leaveOnPageUnload: true,
      success: () => {
        // Join meeting
        ZoomMtg.join({
          signature: credentials.signature,
          sdkKey: credentials.sdkKey,
          meetingNumber: credentials.meetingNumber,
          passWord: credentials.password,
          userName: userName,
          success: () => {
            console.log('✅ Joined meeting:', credentials.topic);
            
            // Step 3: Subscribe to in-meeting events
            subscribeToMeetingEvents();
          },
          error: (err) => {
            console.error('Join error:', err);
          }
        });
      },
      error: (err) => {
        console.error('Init error:', err);
      }
    });
  } catch (error) {
    console.error('Failed to join meeting:', error);
  }
}

// Step 3: Listen to Meeting SDK events
function subscribeToMeetingEvents() {
  // User join events
  ZoomMtg.inMeetingServiceListener('onUserJoin', (data) => {
    console.log('👋 User joined:', data);
    // data.userId, data.userName
    // Update UI: add participant to list
  });
  
  // User leave events
  ZoomMtg.inMeetingServiceListener('onUserLeave', (data) => {
    console.log('👋 User left:', data);
    // Update UI: remove participant from list
  });
  
  // Active speaker detection
  ZoomMtg.inMeetingServiceListener('onActiveSpeaker', (data) => {
    console.log('🎤 Active speaker:', data);
    // data: [{ userId, userName }]
    // Update UI: highlight speaker
  });
  
  // Meeting status changes
  ZoomMtg.inMeetingServiceListener('onMeetingStatus', (data) => {
    console.log('📊 Meeting status:', data);
    // status: 1=connecting, 2=connected, 3=disconnected, 4=reconnecting
  });
  
  // Chat messages
  ZoomMtg.inMeetingServiceListener('onReceiveChatMsg', (data) => {
    console.log('💬 Chat message:', data);
    // Display in custom UI
  });
  
  // Recording status
  ZoomMtg.inMeetingServiceListener('onRecordingChange', (data) => {
    console.log('🔴 Recording status:', data);
    // Show recording indicator
  });
  
  // User updates (audio/video state changes)
  ZoomMtg.inMeetingServiceListener('onUserUpdate', (data) => {
    console.log('🔄 User updated:', data);
    // Update UI: show muted/video off indicators
  });
}

// Usage
joinMeeting('123456789', 'John Doe');
```
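
The listeners above leave the "Update UI" step open. One way to fill it in is to fold each event into a participant roster and re-render from that. This sketch uses the `userId` in the `onUserJoin` payload and the array that `onActiveSpeaker` passes, as noted in the comments above; `applyRosterEvent` and the `speaking` field are hypothetical.

```javascript
// Hypothetical helper: returns a new roster (Map of userId -> user state)
function applyRosterEvent(roster, name, data) {
  const next = new Map(roster);

  switch (name) {
    case 'onUserJoin':
      // Merge so previously known fields are kept
      next.set(data.userId, { ...next.get(data.userId), ...data });
      break;

    case 'onActiveSpeaker': {
      const speakers = new Set(data.map((s) => s.userId));
      for (const [id, user] of roster) {
        next.set(id, { ...user, speaking: speakers.has(id) });
      }
      break;
    }
  }
  return next;
}

// Sample payloads
let roster = new Map();
roster = applyRosterEvent(roster, 'onUserJoin', { userId: 1, userName: 'Ada' });
roster = applyRosterEvent(roster, 'onUserJoin', { userId: 2, userName: 'Lin' });
roster = applyRosterEvent(roster, 'onActiveSpeaker', [{ userId: 2, userName: 'Lin' }]);
console.log(roster.get(2).speaking); // true
```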

**Key Differences from Webhooks/WebSockets:**

| Aspect | Meeting SDK Events | Webhooks/WebSockets |
|--------|-------------------|---------------------|
| **Scope** | Meeting-specific (only joined meeting) | Account-level (all meetings) |
| **Location** | Client-side (browser) | Server-side |
| **Authentication** | SDK signature (JWT) | OAuth access token |
| **Use case** | In-meeting UI updates | Backend processing |
| **Event types** | Participant, audio/video, chat, recording | Meeting lifecycle, participants |

---

## Pattern 4: REST API + RTMS (Bot-Based Real-Time Media + Events)

**When to use:**
- AI transcription, translation, sentiment analysis
- Meeting recording bots
- Real-time media processing (audio/video streams)
- Compliance monitoring

**Skills needed:** `zoom-rest-api` → `rtms`

### Flow Diagram

```
┌────────────────────────────────────────────────────────────────┐
│ SETUP PHASE:                                                    │
│                                                                 │
│ 1. Configure webhook subscription for meeting.rtms_started     │
│ 2. Deploy bot infrastructure                                   │
└────────────────────────────────────────────────────────────────┘
                             │
                             ▼
┌────────────────────────────────────────────────────────────────┐
│ RUNTIME PHASE:                                                  │
│                                                                 │
│ Step 1: GET /meetings/{meetingId} (zoom-rest-api)              │
│         └── Get meeting details                                │
│                                                                 │
│ Step 2: Wait for meeting.rtms_started webhook                  │
│         └── Contains rtmsSessionID, meetingUUID                │
│                                                                 │
│ Step 3: Connect to RTMS WebSocket (rtms)                  │
│         └── wss://rtms.zoom.us/ws                              │
│         └── Subscribe to: audio, video, transcript, chat       │
│                                                                 │
│ Step 4: Receive real-time media + events                       │
│         └── Audio chunks, video frames, transcripts            │
│         └── Events: participant joined/left, speaking status   │
└────────────────────────────────────────────────────────────────┘
```

### Complete Implementation

**See comprehensive implementation:** [rtms/examples/rtms-bot.md](../../rtms/examples/rtms-bot.md)

**Quick Overview:**

```javascript
const axios = require('axios');
const WebSocket = require('ws');

// Step 1: Get meeting details
async function getMeetingDetails(meetingId) {
  const token = await getAccessToken();
  
  const response = await axios.get(
    `https://api.zoom.us/v2/meetings/${meetingId}`,
    { headers: { 'Authorization': `Bearer ${token}` } }
  );
  
  return response.data;
}

// Step 2: Wait for meeting.rtms_started webhook
app.post('/webhooks/zoom', (req, res) => {
  const { event, payload } = req.body;
  
  if (event === 'meeting.rtms_started') {
    const { rtmsSessionID, meetingUUID } = payload.object;
    
    // Step 3: Connect to RTMS
    connectToRTMS(rtmsSessionID, meetingUUID);
  }
  
  res.status(200).send();
});

// Step 3: Connect to RTMS WebSocket
async function connectToRTMS(sessionID, meetingUUID) {
  const token = await getAccessToken();
  
  const ws = new WebSocket('wss://rtms.zoom.us/ws', {
    headers: {
      'Authorization': `Bearer ${token}`,
      'X-Zoom-Session-ID': sessionID
    }
  });
  
  ws.on('open', () => {
    // Subscribe to media types
    ws.send(JSON.stringify({
      type: 'subscribe',
      mediaTypes: ['audio', 'transcript', 'chat']
    }));
  });
  
  ws.on('message', (data) => {
    const message = JSON.parse(data);
    
    // Step 4: Handle real-time media and events
    switch (message.type) {
      case 'audio':
        processAudioChunk(message.data);
        break;
        
      case 'transcript':
        console.log(`📝 Transcript: ${message.data.text}`);
        break;
        
      case 'chat':
        console.log(`💬 Chat: ${message.data.message}`);
        break;
        
      case 'participant_joined':
        console.log(`👋 ${message.data.user_name} joined`);
        break;
        
      case 'participant_left':
        console.log(`👋 ${message.data.user_name} left`);
        break;
    }
  });
}

function processAudioChunk(audioData) {
  // Process raw audio for transcription, analysis, etc.
}
```

**RTMS Events (Different from Webhooks):**

| Event Type | Source | Data |
|------------|--------|------|
| `participant_joined` | RTMS WebSocket | Real-time when user joins |
| `participant_left` | RTMS WebSocket | Real-time when user leaves |
| `active_speaker_change` | RTMS WebSocket | Current speaker info |
| `audio` | RTMS WebSocket | Raw audio stream (PCM) |
| `video` | RTMS WebSocket | Raw video frames |
| `transcript` | RTMS WebSocket | Live transcription |
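
As a starting point for the `processAudioChunk` stub, this sketch measures the duration and loudness (RMS) of one PCM chunk. It assumes the chunk is already decoded to a `Buffer` of 16-bit little-endian mono samples at 16 kHz; check the format your stream actually uses. `describePcmChunk` is a hypothetical helper.

```javascript
// Assumption: 16-bit little-endian mono PCM at 16 kHz
const SAMPLE_RATE = 16000;
const BYTES_PER_SAMPLE = 2;

// Hypothetical helper: duration in ms and RMS level in the range [0, 1]
function describePcmChunk(buffer) {
  const samples = Math.floor(buffer.length / BYTES_PER_SAMPLE);
  let sumSquares = 0;

  for (let i = 0; i < samples; i++) {
    // Scale each signed 16-bit sample to [-1, 1)
    const sample = buffer.readInt16LE(i * BYTES_PER_SAMPLE) / 32768;
    sumSquares += sample * sample;
  }

  return {
    durationMs: (samples * 1000) / SAMPLE_RATE,
    rms: samples > 0 ? Math.sqrt(sumSquares / samples) : 0
  };
}

// 640 bytes = 320 samples = 20 ms of silence
console.log(describePcmChunk(Buffer.alloc(640))); // { durationMs: 20, rms: 0 }
```

A low RMS value can be used to skip silent chunks before sending audio to a transcription service.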

---

## Pattern 5: REST API + Reports (Historical Data, Not Real-Time Events)

**When to use:**
- Historical analysis, batch processing
- Audit logs, compliance reports
- No real-time requirements
- Backup/recovery systems

**Skills needed:** `zoom-rest-api` only

### Implementation

```javascript
// Get meeting details
async function getMeetingDetails(meetingId) {
  const token = await getAccessToken();
  
  const response = await axios.get(
    `https://api.zoom.us/v2/meetings/${meetingId}`,
    { headers: { 'Authorization': `Bearer ${token}` } }
  );
  
  return response.data;
}

// Poll for meeting participants report (after meeting ends)
async function getMeetingParticipantsReport(meetingId) {
  const token = await getAccessToken();
  
  // Get past meeting details
  const response = await axios.get(
    `https://api.zoom.us/v2/past_meetings/${meetingId}`,
    { headers: { 'Authorization': `Bearer ${token}` } }
  );
  
  return response.data;
}

// Get detailed participant report
async function getParticipantsList(meetingId) {
  const token = await getAccessToken();
  
  const response = await axios.get(
    `https://api.zoom.us/v2/report/meetings/${meetingId}/participants`,
    { headers: { 'Authorization': `Bearer ${token}` } }
  );
  
  return response.data.participants;
}

// Usage: Retrieve meeting + get historical data
async function analyzeMeeting(meetingId) {
  // Get meeting metadata
  const meeting = await getMeetingDetails(meetingId);
  console.log(`Meeting: ${meeting.topic}`);
  
  // Wait for meeting to end, then get reports
  // (typically poll or wait for meeting.ended webhook)
  
  const participants = await getParticipantsList(meetingId);
  console.log(`Total participants: ${participants.length}`);
  
  participants.forEach(p => {
    console.log(`- ${p.name}: ${p.duration} minutes`);
  });
}
```
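
A person who drops and rejoins can show up as several rows in the report, so the row count is not a headcount. This sketch merges rows per person. It uses each row's `name`, `duration`, and optional `user_email`; `summarizeAttendance` and the sample rows are hypothetical.

```javascript
// Hypothetical helper: merges report rows that belong to the same person
function summarizeAttendance(rows) {
  const byPerson = new Map();

  for (const row of rows) {
    // Prefer email as the key, fall back to display name
    const key = row.user_email || row.name;
    const entry = byPerson.get(key) ?? { name: row.name, sessions: 0, duration: 0 };
    entry.sessions += 1;
    entry.duration += row.duration;
    byPerson.set(key, entry);
  }
  return [...byPerson.values()];
}

const summary = summarizeAttendance([
  { name: 'Ada', user_email: 'ada@example.com', duration: 600 },
  { name: 'Guest', user_email: '', duration: 300 },
  { name: 'Ada', user_email: 'ada@example.com', duration: 900 }
]);
console.log(summary.length); // 2
```

Falling back to the display name can merge two different guests who share a name, so treat those totals as approximate.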

**Not Real-Time Events:**
- Reports API only provides historical data after meeting ends
- Not suitable for real-time monitoring
- No WebSocket/webhook integration
- Use for: auditing, analytics, compliance

---

## Comparison: When to Use Each Pattern

| Pattern | Latency | Scope | Setup Complexity | Best For |
|---------|---------|-------|------------------|----------|
| **Webhooks** | Medium | Account-level | Low | Standard backend processing |
| **WebSockets** | Low | Account-level | Medium | Real-time dashboards, no exposed endpoint |
| **Meeting SDK** | Very Low | Meeting-specific | Low | In-meeting UI, participant views |
| **RTMS** | Very Low | Meeting-specific | High | AI transcription, recording bots |
| **Reports API** | N/A (historical) | Account-level | Low | Batch processing, analytics |
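
The table can be read as an ordered set of questions. This sketch encodes one plausible ordering and returns the skill to pair with the initial REST call; `chooseSkill`, its flags, and the order of the checks are assumptions, and real systems often combine patterns.

```javascript
// Hypothetical helper: maps requirements to the skill that delivers the events
function chooseSkill({
  needsMedia = false,       // audio, video, or live transcript
  inMeetingUi = false,      // user joins from your web app
  realTime = true,          // false = historical data is enough
  lowLatency = false,
  canExposeEndpoint = true  // public HTTPS endpoint allowed
} = {}) {
  if (needsMedia) return 'rtms';
  if (inMeetingUi) return 'zoom-meeting-sdk';
  if (!realTime) return 'zoom-rest-api'; // Reports API only
  if (lowLatency || !canExposeEndpoint) return 'zoom-websockets';
  return 'webhooks';
}

console.log(chooseSkill());                             // webhooks
console.log(chooseSkill({ canExposeEndpoint: false })); // zoom-websockets
```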

---

## Skill Chaining Summary

| Scenario | Skills Chain | Order |
|----------|--------------|-------|
| Backend event processing | `zoom-rest-api` → `webhooks` | 1. Get meeting, 2. Filter webhook events |
| Low-latency monitoring | `zoom-rest-api` → `zoom-websockets` | 1. Get meeting, 2. Filter WebSocket events |
| Custom meeting UI | `zoom-rest-api` → `zoom-meeting-sdk` | 1. Get details, 2. Join meeting, 3. Listen to SDK events |
| AI transcription bot | `zoom-rest-api` → `rtms` | 1. Get meeting, 2. Wait for webhook, 3. Connect to RTMS |
| Historical analysis | `zoom-rest-api` only | 1. Get meeting, 2. Poll reports after meeting ends |

---

## Authorization Requirements

**All patterns require different OAuth scopes:**

| Pattern | Required Scopes |
|---------|----------------|
| REST API | `meeting:read:admin` or `meeting:read` |
| Webhooks | Event subscription in app config |
| WebSockets | Server-to-Server OAuth + event subscription |
| Meeting SDK | SDK Key/Secret + signature generation |
| RTMS | `meeting:read:admin` + RTMS-enabled account |

**See also**: [Authorization Patterns](../references/authorization-patterns.md) for complete scope validation strategies.
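
As a quick pre-flight check, a service can compare the scopes granted to its token with the ones it needs before calling the API. This sketch assumes the token response exposes a space-separated `scope` string, as in standard OAuth 2.0; `hasAnyScope` is hypothetical, and your app's scope names may differ from those listed here.

```javascript
// Hypothetical helper: true if at least one accepted scope was granted
function hasAnyScope(scopeString, accepted) {
  // Assumption: scopes are separated by whitespace
  const granted = new Set((scopeString ?? '').split(/\s+/).filter(Boolean));
  return accepted.some((scope) => granted.has(scope));
}

const READ_MEETING = ['meeting:read:admin', 'meeting:read'];

console.log(hasAnyScope('user:read meeting:read', READ_MEETING)); // true
console.log(hasAnyScope('user:read', READ_MEETING));              // false
```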

---

## Common Pitfalls

### ❌ Misconception: "Subscribe to Events for a Specific Meeting"

**Reality**: Most Zoom event systems are **account-level**, not meeting-specific.

| What You Think | What Actually Happens |
|----------------|----------------------|
| "Subscribe to events for meeting 123456789" | You receive events for ALL meetings in the account |
| "Dynamically enable webhooks when meeting starts" | Webhooks are configured per app in the Marketplace portal, not per meeting at runtime |
| "Create a webhook subscription per meeting" | One subscription receives events for all meetings |

**Solution**: Filter events by meeting ID in your handler code.
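
Filtering by ID alone mixes together occurrences of a recurring meeting, since they share the meeting ID while each instance gets its own UUID. This sketch filters by ID and then groups by instance, assuming events carry `payload.object.uuid`; `groupByInstance` and the sample events are hypothetical.

```javascript
// Hypothetical helper: Map of instance UUID -> event names, for one meeting ID
function groupByInstance(events, meetingId) {
  const instances = new Map();

  for (const { event, payload } of events) {
    const object = payload?.object;
    if (String(object?.id) !== String(meetingId)) continue; // other meetings

    // Assumption: uuid identifies one run of the meeting
    const names = instances.get(object.uuid) ?? [];
    names.push(event);
    instances.set(object.uuid, names);
  }
  return instances;
}

const grouped = groupByInstance([
  { event: 'meeting.started', payload: { object: { id: 123456789, uuid: 'run-1' } } },
  { event: 'meeting.started', payload: { object: { id: 987654321, uuid: 'other' } } },
  { event: 'meeting.ended', payload: { object: { id: 123456789, uuid: 'run-1' } } },
  { event: 'meeting.started', payload: { object: { id: 123456789, uuid: 'run-2' } } }
], '123456789');
console.log(grouped.size); // 2
```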

### ❌ Misconception: "All Events Are the Same"

**Reality**: Different event systems provide different event types:

| Event System | Events |
|--------------|--------|
| **Webhooks** | Meeting lifecycle: started, ended, participant_joined/left, recording_completed |
| **WebSockets** | Same as webhooks, but lower latency |
| **Meeting SDK** | In-meeting: onUserJoin, onActiveSpeaker, onUserUpdate, onReceiveChatMsg |
| **RTMS** | Real-time media: participant events + audio/video streams + transcripts |

**Solution**: Choose the right event system for your use case (see comparison table above).
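
If an application combines systems, the same fact (a user joined) arrives under different names and payload shapes. One approach is to translate each into a shared internal form. This sketch reuses the field names from the earlier examples; `normalizeParticipantEvent` is hypothetical.

```javascript
const KINDS = new Map([
  ['meeting.participant_joined', 'join'],  // Webhooks / WebSockets
  ['meeting.participant_left', 'leave'],
  ['onUserJoin', 'join']                   // Meeting SDK
]);

// Hypothetical helper: `data` is the webhook payload or the SDK callback argument
function normalizeParticipantEvent(name, data) {
  const kind = KINDS.get(name);
  if (!kind) return null; // not one of the mapped events

  const userName = name.startsWith('meeting.')
    ? data.object.participant.user_name
    : data.userName;
  return { kind, userName };
}

console.log(normalizeParticipantEvent('onUserJoin', { userId: 1, userName: 'Ada' }));
// { kind: 'join', userName: 'Ada' }
```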

---

## Related Use Cases

- **[Meeting Details with Events](meeting-details-with-events.md)** - Expanded webhook implementation
- **[Meeting Bots](meeting-bots.md)** - Building RTMS bots for transcription
- **[Recording & Transcription](recording-transcription.md)** - Download recordings after meeting ends

---

## Resources

- **REST API**: https://developers.zoom.us/docs/api/rest/reference/zoom-api/methods/#tag/Meetings
- **Webhooks**: https://developers.zoom.us/docs/api/rest/webhook-reference/
- **WebSockets**: https://developers.zoom.us/docs/api/websockets/
- **Meeting SDK**: https://developers.zoom.us/docs/meeting-sdk/web/
- **RTMS**: https://developers.zoom.us/docs/rtms/
