# Rivet Event-Driven API Orchestrator

Use Rivet's typed module clients to build a Node.js backend that handles Zoom webhook events and calls the Zoom REST API in response.

## When to Use

- You need both event-driven workflows and API calls in one service.
- You want to write less custom OAuth and webhook boilerplate.
- You are composing multiple Zoom surfaces (Team Chat, Meetings, Users, Phone, Video SDK API).

## Skill Chain

- [rivet-sdk](../../rivet-sdk/SKILL.md)
- [oauth](../../oauth/SKILL.md)
- [rest-api](../../rest-api/SKILL.md)
- [team-chat](../../team-chat/SKILL.md)

## Architecture

```text
Zoom Events -> Rivet webEventConsumer -> business logic -> Rivet endpoints.* -> Zoom APIs
```
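
A minimal sketch of these layers, using in-memory stand-ins instead of the Rivet package. The names `webEventConsumer` and `endpoints` come from the diagram. `onSlashCommand`, `endpoints.chatChannels.listUsersChannels`, and `payload.userId` follow the rivet-sdk multi-client pattern. The `dispatch` method is this sketch's own helper for simulating an incoming command.

```javascript
// Stand-in for Rivet's webEventConsumer; `dispatch` is this sketch's own helper.
function createWebEventConsumer() {
  const handlers = new Map();
  return {
    onSlashCommand(command, handler) {
      handlers.set(command, handler);
    },
    async dispatch({ command, payload }) {
      const handler = handlers.get(command);
      // This stand-in ignores commands with no registered handler.
      return handler ? handler({ payload }) : undefined;
    },
  };
}

// Business logic: a pure function with no knowledge of webhooks or HTTP.
function planChannelLookup(payload) {
  return { path: { userId: payload.userId } };
}

// Stand-in for endpoints.*: records the call instead of reaching Zoom APIs.
const sent = [];
const endpoints = {
  chatChannels: {
    async listUsersChannels(request) {
      sent.push(request);
      return { data: { channels: [] } };
    },
  },
};

// Wiring: event -> business logic -> endpoint.
const webEventConsumer = createWebEventConsumer();
webEventConsumer.onSlashCommand("channels", ({ payload }) =>
  endpoints.chatChannels.listUsersChannels(planChannelLookup(payload))
);

// Simulate one incoming event.
const delivery = webEventConsumer.dispatch({
  command: "channels",
  payload: { userId: "user-123" },
});
delivery.then(() => console.log(sent[0].path.userId)); // prints "user-123"
```

Keeping the business logic pure means it can be unit tested without a receiver, credentials, or network access.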

## High-Level Flow

1. Instantiate a Rivet module client for each Zoom surface the service uses.
2. Register webhook event handlers on the clients that receive events.
3. Start each receiver and expose its `/zoom/events` endpoint.
4. Call the typed endpoint wrappers from the event handlers.
5. Persist application state and OAuth tokens, then return results to the user.
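
The five steps can be sketched with two module clients, where an event received by one client triggers a call on the other. `StubClient` is a stand-in, not the Rivet API. Its `port` option, `start()`, `webEventConsumer.event(...)`, and `endpoints.chatChannels.listUsersChannels` follow the rivet-sdk examples, its `endpoints` option only injects sample data, and an in-memory map replaces the HTTP receivers.

```javascript
// Simulated network: "<port>/zoom/events" -> receiver function.
const receivers = new Map();

// Stand-in for a Rivet module client.
class StubClient {
  constructor({ port, endpoints = {} }) {
    this.port = port;
    this.endpoints = endpoints;
    this.handlers = new Map();
    this.webEventConsumer = {
      event: (name, handler) => this.handlers.set(name, handler),
    };
  }

  async start() {
    const key = `${this.port}/zoom/events`;
    if (receivers.has(key)) throw new Error(`port ${this.port} already in use`);
    receivers.set(key, async ({ event, payload }) =>
      this.handlers.get(event)?.({ payload })
    );
  }
}

// Stand-in for durable storage of state (and tokens).
const store = new Map();

async function main() {
  // 1. Instantiate module clients, each on its own port.
  const meetings = new StubClient({ port: 8080 });
  const teamchat = new StubClient({
    port: 8081,
    endpoints: {
      chatChannels: {
        listUsersChannels: async () => ({ data: { channels: [{ name: "general" }] } }),
      },
    },
  });

  // 2. Register a handler.
  meetings.webEventConsumer.event("meeting.ended", async ({ payload }) => {
    // 4. Call an endpoint wrapper on a different module client.
    const response = await teamchat.endpoints.chatChannels.listUsersChannels({
      path: { userId: payload.object.host_id },
    });
    const names = (response.data?.channels || []).map((x) => x.name).join(", ");
    // 5. Persist state and return a user-visible result.
    store.set(payload.object.id, { hostChannels: names, status: "ended" });
    return `Meeting ${payload.object.id} ended; host channels: ${names}`;
  });

  // 3. Start the receivers.
  await Promise.all([meetings.start(), teamchat.start()]);

  // Simulate a webhook delivered to the meetings receiver.
  return receivers.get("8080/zoom/events")({
    event: "meeting.ended",
    payload: { object: { id: "m-1", host_id: "u-1" } },
  });
}

const result = main();
result.then(console.log); // prints "Meeting m-1 ended; host channels: general"
```

Handlers are registered before the receivers start, so an event that arrives right after startup is not dropped.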

## Key Risks

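- Incorrect per-module port mapping: events are routed to another module's receiver and never reach the intended handler.
- OAuth redirect or state mismatch: the redirect URL differs from the one registered for the app, or the `state` returned to the callback differs from the one sent.
- Scope mismatch: the access token lacks a scope that an endpoint call requires.
- Event payload drift: fields that handlers depend on are renamed, moved, or removed across versions.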
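
Each of these risks can be caught early with a small check. This is a library-agnostic sketch: the helper names, module names, ports, scope strings, and field paths are hypothetical, and granted scopes are assumed to arrive as a space-delimited string as in OAuth 2.0.

```javascript
const { randomBytes } = require("node:crypto");

// Port mapping: flag shared ports and routes that target the wrong port.
// Both arguments are assumed to map module name -> port.
function checkPortMap(listeners, routes) {
  const problems = [];
  const owners = new Map();
  for (const [name, port] of Object.entries(listeners)) {
    if (owners.has(port)) {
      problems.push(`${name} shares port ${port} with ${owners.get(port)}`);
    } else {
      owners.set(port, name);
    }
    if (routes[name] !== port) {
      problems.push(`${name} listens on ${port} but is routed to ${routes[name]}`);
    }
  }
  return problems;
}

// OAuth redirect: compare exact strings, with no URL normalization.
function isRegisteredRedirect(url, registered) {
  return registered.includes(url);
}

// OAuth state: random, bound to a session, and valid only once.
function createStateStore() {
  const pending = new Map(); // state -> session id
  return {
    issue(sessionId) {
      const state = randomBytes(16).toString("hex");
      pending.set(state, sessionId);
      return state;
    },
    consume(state, sessionId) {
      const ok = pending.has(state) && pending.get(state) === sessionId;
      pending.delete(state);
      return ok;
    },
  };
}

// Scopes: list the required scopes that were not granted.
function missingScopes(grantedScopes, required) {
  const granted = new Set(grantedScopes.split(/\s+/).filter(Boolean));
  return required.filter((scope) => !granted.has(scope));
}

// Payload drift: list dotted field paths that resolve to undefined.
function missingFields(payload, paths) {
  return paths.filter(
    (path) => path.split(".").reduce((v, key) => v?.[key], payload) === undefined
  );
}

// Hypothetical inputs.
console.log(checkPortMap({ meetings: 8080 }, { meetings: 8081 }));
console.log(missingScopes("example:read", ["example:read", "example:write"]));
console.log(missingFields({ object: { id: 1 } }, ["object.id", "object.host"]));
```

The port check fits best at startup, the redirect and state checks in the OAuth flow, the scope check after a token is issued, and the field check at the top of each handler. A production state store would also need expiry and shared storage across instances.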

## See Also

- [rivet-sdk examples](../../rivet-sdk/examples/getting-started-pattern.md)
- [rivet-sdk multi-client pattern](../../rivet-sdk/examples/multi-client-pattern.md)
- [rivet-sdk runbook](../../rivet-sdk/RUNBOOK.md)
