# Building a SaaS App with Zoom OAuth Integration

Create a multi-tenant SaaS application that integrates with Zoom using User OAuth for per-user authorization.

## Scenario

You're building a meeting scheduling SaaS that needs to:
- Allow users to authorize your app to access their Zoom account
- Create meetings on behalf of users
- List each user's meetings
- Store and refresh tokens securely per user
- Handle token expiration and refresh automatically

## Required Skills

1. **oauth** - User authorization flow, token management
2. **zoom-rest-api** - Meeting creation and management endpoints

## Architecture

```
User Browser → Your SaaS App → Zoom OAuth → Zoom APIs
                 ↓
           Database (user tokens)
```
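
The database box in the diagram holds one token record per user. A minimal in-memory sketch of that record follows. `TokenStore`, its methods, and the `zoom_user_id` column are hypothetical; the other three column names match the ones used later in this guide.

```javascript
// Hypothetical in-memory stand-in for the token table in the diagram
class TokenStore {
  constructor() {
    this.rows = new Map(); // Keyed by your app's user ID
  }

  // The caller is expected to pass tokens that are already encrypted
  save(appUserId, { zoomUserId, accessToken, refreshToken, expiry }) {
    this.rows.set(appUserId, {
      zoom_user_id: zoomUserId, // Assumed column: links Zoom events to app users
      zoom_access_token: accessToken,
      zoom_refresh_token: refreshToken,
      token_expiry: expiry
    });
  }

  get(appUserId) {
    return this.rows.get(appUserId) || null;
  }

  // Removes every record tied to a Zoom user and returns how many were removed
  deleteByZoomUserId(zoomUserId) {
    let removed = 0;
    for (const [appUserId, row] of this.rows) {
      if (row.zoom_user_id === zoomUserId) {
        this.rows.delete(appUserId);
        removed += 1;
      }
    }
    return removed;
  }
}
```

Storing both IDs matters because your sessions identify users by your own ID, while Zoom events identify them by their Zoom ID. One way to get the Zoom ID is to call `GET /v2/users/me` right after authorization.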

## Implementation Steps

### 1. OAuth Setup (oauth)

**Configure app in Zoom Marketplace:**
- App Type: OAuth
- Redirect URL: `https://yourapp.com/oauth/callback`
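- Required scopes: `meeting:write`, `meeting:read`, `user:read` (classic scope names; apps that use granular scopes select the per-endpoint equivalents, such as `meeting:write:meeting`)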
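
The later steps need the app credentials and redirect URL from this setup. A minimal sketch of loading them at startup, assuming they live in environment variables; `loadConfig` and the `ZOOM_*` names are hypothetical, while `CIPHER_KEY` is the name used in the encryption section.

```javascript
// Hypothetical helper; the ZOOM_* variable names are assumptions
function loadConfig(env = process.env) {
  const required = [
    'ZOOM_CLIENT_ID',
    'ZOOM_CLIENT_SECRET',
    'ZOOM_REDIRECT_URI',
    'CIPHER_KEY'
  ];

  // Fail at startup instead of midway through a user's OAuth flow
  const missing = required.filter((name) => !env[name]);
  if (missing.length > 0) {
    throw new Error(`Missing environment variables: ${missing.join(', ')}`);
  }

  return {
    CLIENT_ID: env.ZOOM_CLIENT_ID,
    CLIENT_SECRET: env.ZOOM_CLIENT_SECRET,
    REDIRECT_URI: env.ZOOM_REDIRECT_URI,
    CIPHER_KEY: env.CIPHER_KEY
  };
}
```

Keep `ZOOM_REDIRECT_URI` identical to the Redirect URL registered in the Marketplace, since a mismatch causes the authorization request to be rejected.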

**See:** `oauth/concepts/oauth-flows.md#user-authorization-oauth`

### 2. User Authorization Flow (oauth)

```javascript
// Redirect user to Zoom authorization
app.get('/connect-zoom', (req, res) => {
  const state = generateSecureState();
  req.session.oauthState = state;
  
  res.redirect(
    `https://zoom.us/oauth/authorize?` +
    `response_type=code&` +
    `client_id=${CLIENT_ID}&` +
    `redirect_uri=${REDIRECT_URI}&` +
    `state=${state}`
  );
});
```
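
After the user responds, Zoom sends the browser back to the Redirect URL with `code` and `state` query parameters. A minimal sketch of that callback, assuming Express-style `req`/`res`; `createCallbackHandler`, `verifyState` (compares `state` with `req.session.oauthState`), `saveTokens`, and the `/dashboard` path are hypothetical.

```javascript
// Hypothetical factory; verifyState and saveTokens are assumed helpers
function createCallbackHandler({ verifyState, exchangeCode, saveTokens }) {
  return async (req, res, next) => {
    const { code, state, error } = req.query;

    // Check state before trusting anything else in the query string
    if (!verifyState(req.session, state)) {
      return res.status(403).send('Invalid state');
    }

    // No code means there is nothing to exchange
    if (error || !code) {
      return res.status(400).send('Authorization was not granted');
    }

    try {
      const tokens = await exchangeCode(code);
      await saveTokens(req.session.userId, tokens);
      res.redirect('/dashboard'); // Assumed landing page
    } catch (err) {
      next(err);
    }
  };
}

// Usage:
// app.get('/oauth/callback', createCallbackHandler({ verifyState, exchangeCode, saveTokens }));
```

Passing the helpers in as arguments lets you test the handler without calling Zoom.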

**See:** `oauth/examples/user-oauth-mysql.md`

### 3. Token Storage (oauth)

Encrypt each user's tokens before storing them:

```javascript
// After OAuth callback
const { access_token, refresh_token } = await exchangeCode(code);

await db.users.update({
  zoom_access_token: encrypt(access_token),
  zoom_refresh_token: encrypt(refresh_token),
  token_expiry: Date.now() + 3600000
}, { where: { id: userId } });
```
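
`exchangeCode` here and `refreshToken` in the next step both post to Zoom's token endpoint with a different `grant_type`. A minimal sketch of the two, assuming Node 18+ for the global `fetch`; `requestToken`, `createTokenClient`, and the config fields are hypothetical.

```javascript
// Hypothetical helper shared by both grant types
async function requestToken(params, { clientId, clientSecret, fetchImpl = fetch }) {
  const credentials = Buffer.from(`${clientId}:${clientSecret}`).toString('base64');

  const response = await fetchImpl('https://zoom.us/oauth/token', {
    method: 'POST',
    headers: {
      Authorization: `Basic ${credentials}`,
      'Content-Type': 'application/x-www-form-urlencoded'
    },
    body: new URLSearchParams(params).toString()
  });

  if (!response.ok) {
    throw new Error(`HTTP ${response.status}`);
  }
  const data = await response.json();
  return data;
}

// Hypothetical factory; config holds clientId, clientSecret, and redirectUri
function createTokenClient(config) {
  return {
    exchangeCode: (code) =>
      requestToken(
        { grant_type: 'authorization_code', code, redirect_uri: config.redirectUri },
        config
      ),
    refreshToken: (token) =>
      requestToken({ grant_type: 'refresh_token', refresh_token: token }, config)
  };
}
```

`refreshToken` expects the plaintext token, so decrypt the stored value before calling it.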

**See:** `oauth/concepts/token-lifecycle.md#user-oauth--device-flow-token-lifecycle`

### 4. Auto-Refresh Middleware (oauth)

```javascript
// Automatically refresh expired tokens
const zoomTokenMiddleware = async (req, res, next) => {
  const user = await db.users.findByPk(req.session.userId);
  
  if (isTokenExpired(user.token_expiry)) {
    const newTokens = await refreshToken(user.zoom_refresh_token);
    await updateUserTokens(user.id, newTokens);
    req.zoomToken = newTokens.access_token;
  } else {
    req.zoomToken = decrypt(user.zoom_access_token);
  }
  
  next();
};
```
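
Two details affect how reliable this middleware is: refreshing slightly before the stored expiry, and not refreshing twice at once for the same user, since the second call may send a refresh token the first call already replaced. A minimal sketch of both; the five-minute buffer, `refreshOnce`, and `doRefresh` are assumptions.

```javascript
// Assumed safety margin so a token does not expire mid-request
const EXPIRY_BUFFER_MS = 5 * 60 * 1000;

// tokenExpiry is a millisecond timestamp, as stored in token_expiry
function isTokenExpired(tokenExpiry, now = Date.now()) {
  return now >= Number(tokenExpiry) - EXPIRY_BUFFER_MS;
}

const inFlight = new Map(); // userId -> pending refresh promise

// Hypothetical helper: concurrent callers for one user share a single refresh
function refreshOnce(userId, doRefresh) {
  if (!inFlight.has(userId)) {
    const pending = Promise.resolve()
      .then(doRefresh)
      .finally(() => inFlight.delete(userId)); // Clear on success or failure
    inFlight.set(userId, pending);
  }
  return inFlight.get(userId);
}
```

`doRefresh` should reload the user row, refresh, and save the new tokens, so it always starts from the latest refresh token. The `Map` only coordinates requests within one process; multiple instances would need a shared lock, such as a database row lock.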

**See:** `oauth/examples/token-refresh.md`

### 5. Create Meetings (zoom-rest-api)

```javascript
app.post('/api/meetings', zoomTokenMiddleware, async (req, res) => {
  const meeting = await axios.post(
    'https://api.zoom.us/v2/users/me/meetings',
    {
      topic: req.body.topic,
      type: 2, // Scheduled meeting
      start_time: req.body.start_time,
      duration: req.body.duration
    },
    {
      headers: { Authorization: `Bearer ${req.zoomToken}` }
    }
  );
  
  res.json(meeting.data);
});
```
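
The scenario also calls for listing a user's meetings, which is a `GET` on the same path with paginated results. A minimal sketch, assuming Node 18+ for the global `fetch` (used here in place of `axios`); `listAllMeetings` and the page size of 100 are assumptions.

```javascript
// Hypothetical helper: follows next_page_token until no pages remain
async function listAllMeetings(accessToken, fetchImpl = fetch) {
  const meetings = [];
  let nextPageToken = '';

  do {
    const url = new URL('https://api.zoom.us/v2/users/me/meetings');
    url.searchParams.set('page_size', '100'); // Assumed page size
    if (nextPageToken) {
      url.searchParams.set('next_page_token', nextPageToken);
    }

    const response = await fetchImpl(url.toString(), {
      headers: { Authorization: `Bearer ${accessToken}` }
    });
    if (!response.ok) {
      throw new Error(`List meetings failed: HTTP ${response.status}`);
    }

    const page = await response.json();
    meetings.push(...(page.meetings || []));
    nextPageToken = page.next_page_token;
  } while (nextPageToken);

  return meetings;
}
```

In a route guarded by `zoomTokenMiddleware`, call it as `listAllMeetings(req.zoomToken)`.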

**See:** `zoom-rest-api` skill for endpoint documentation

## Security Considerations

### Token Encryption (oauth)

**MUST encrypt tokens at rest:**
```javascript
const crypto = require('crypto');

function encrypt(text) {
  const cipher = crypto.createCipher('aes-256-cbc', process.env.CIPHER_KEY);
  return cipher.update(text, 'utf8', 'hex') + cipher.final('hex');
}
```
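
The refresh middleware also needs a way to decrypt. A minimal sketch of a matched pair follows; it swaps AES-256-CBC for AES-256-GCM so that a tampered value fails to decrypt. `encryptToken`, `decryptToken`, and the `iv:tag:ciphertext` storage format are assumptions.

```javascript
const crypto = require('crypto');

// Hypothetical pair; key must be a 32-byte Buffer
function encryptToken(text, key) {
  const iv = crypto.randomBytes(12); // Never reuse an IV with the same key
  const cipher = crypto.createCipheriv('aes-256-gcm', key, iv);
  const data = Buffer.concat([cipher.update(text, 'utf8'), cipher.final()]);

  // Assumed storage format: iv:tag:ciphertext, each part hex-encoded
  return [iv, cipher.getAuthTag(), data].map((part) => part.toString('hex')).join(':');
}

function decryptToken(payload, key) {
  const [iv, tag, data] = payload.split(':').map((part) => Buffer.from(part, 'hex'));
  const decipher = crypto.createDecipheriv('aes-256-gcm', key, iv, { authTagLength: 16 });
  decipher.setAuthTag(tag);

  // final() throws if the key is wrong or the data was modified
  return Buffer.concat([decipher.update(data), decipher.final()]).toString('utf8');
}
```

Use the two functions together: `decryptToken` cannot read values written by the CBC `encrypt` function.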

**See:** `oauth/examples/user-oauth-mysql.md#token-encryption`

### State Parameter (oauth)

**Prevent CSRF attacks:**
```javascript
const crypto = require('crypto');

const state = crypto.randomBytes(16).toString('hex');
req.session.oauthState = state; // Reject the callback if its state does not match
```
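
Generating `state` only helps if the callback checks it. A minimal sketch of that check; `verifyState` is a hypothetical name, and making the value single-use is a design choice of this sketch.

```javascript
const crypto = require('crypto');

// Hypothetical helper: true only if returnedState matches the session value
function verifyState(session, returnedState) {
  const expected = session.oauthState;
  delete session.oauthState; // Single use, so a replayed callback fails

  // Query values can be missing or parsed as arrays
  if (typeof expected !== 'string' || typeof returnedState !== 'string') {
    return false;
  }

  const a = Buffer.from(expected);
  const b = Buffer.from(returnedState);

  // timingSafeEqual throws on unequal lengths, so compare lengths first
  return a.length === b.length && crypto.timingSafeEqual(a, b);
}
```

Call it as `verifyState(req.session, req.query.state)` before exchanging the authorization code.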

**See:** `oauth/concepts/state-parameter.md`

## Handling Edge Cases

### User Revokes Access (webhooks)

Listen for the `app_deauthorized` webhook and delete that user's stored tokens:

```javascript
app.post('/webhooks/zoom', (req, res) => {
  if (req.body.event === 'app_deauthorized') {
    const userId = req.body.payload.user_id;
    await deleteUserZoomTokens(userId);
  }
});
```
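
This endpoint deletes data, so it should confirm that a request came from Zoom before acting on it. A minimal sketch, assuming Zoom's HMAC-SHA256 scheme over `v0:{timestamp}:{body}` with the `x-zm-signature` and `x-zm-request-timestamp` headers; confirm the details in the `webhooks` skill. `isValidZoomSignature` and its parameters are hypothetical.

```javascript
const crypto = require('crypto');

// Hypothetical helper; secretToken is the app's webhook secret token
function isValidZoomSignature(headers, rawBody, secretToken) {
  const timestamp = headers['x-zm-request-timestamp'];
  const received = headers['x-zm-signature'];
  if (typeof timestamp !== 'string' || typeof received !== 'string') {
    return false;
  }

  // Assumed signing scheme: v0=HMAC-SHA256(secret, "v0:timestamp:body") in hex
  const hash = crypto
    .createHmac('sha256', secretToken)
    .update(`v0:${timestamp}:${rawBody}`)
    .digest('hex');

  const expected = Buffer.from(`v0=${hash}`);
  const actual = Buffer.from(received);
  return expected.length === actual.length && crypto.timingSafeEqual(expected, actual);
}
```

Pass the raw request body as a string, because re-serializing parsed JSON can change the bytes. Respond with 401 and skip the deletion when the check fails.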

**Chain to:** `webhooks` skill for webhook setup

### Refresh Token Expired (oauth)

```javascript
try {
  await refreshToken(user.zoom_refresh_token);
} catch (error) {
  if (error.code === 4735) {
    // Refresh token expired - prompt re-authorization
    res.redirect('/connect-zoom');
  }
}
```
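
A redirect suits page loads, but a script calling `/api/meetings` usually needs a JSON response it can act on. A minimal sketch of handling both cases in one Express error handler; `zoomAuthErrorHandler`, the `/api/` prefix check, and the response fields are assumptions.

```javascript
// Hypothetical handler; Express treats four-argument functions as error handlers
function zoomAuthErrorHandler(error, req, res, next) {
  if (error.code !== 4735) {
    return next(error); // Not a re-authorization case
  }

  // Assumption: JSON endpoints are mounted under /api/
  if (req.originalUrl.startsWith('/api/')) {
    return res.status(401).json({
      error: 'zoom_reauthorization_required', // Assumed field values
      reconnect_url: '/connect-zoom'
    });
  }

  return res.redirect('/connect-zoom');
}

// Usage: register after all routes
// app.use(zoomAuthErrorHandler);
```

The frontend can then send the browser to `reconnect_url` to restart the authorization flow.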

**See:** `oauth/troubleshooting/token-issues.md`

## Testing Checklist

- [ ] User authorization flow completes and rejects a mismatched `state`
- [ ] Tokens stored encrypted in the database
- [ ] Tokens auto-refresh before expiration
- [ ] Meetings created successfully via the API
- [ ] Deauthorization webhook deletes the user's stored tokens
- [ ] Expired refresh token prompts re-authorization

## Related Use Cases

- `meeting-automation.md` - Advanced meeting scheduling
- `user-and-meeting-creation.md` - Bulk user/meeting operations
- `recording-download-pipeline.md` - Download recordings via API

## Skills Used

- **oauth** (primary) - User OAuth, token management, PKCE
- **zoom-rest-api** - Meeting and user API endpoints
- **webhooks** - Deauthorization notifications
