# Scribe Transcription Pipeline

Use AI Services Scribe when the input already exists as a file or storage object and the output should be a transcript, delivered either as a JSON payload or as transcript files.

## Skill Chain

- Primary: [../../scribe/SKILL.md](../../scribe/SKILL.md)
- Optional storage/download source: [../../rest-api/SKILL.md](../../rest-api/SKILL.md)
- Optional webhook hardening: [../../webhooks/SKILL.md](../../webhooks/SKILL.md)

## When to Use Scribe

Use `scribe` for:
- immediate transcription of a single uploaded file
- background transcription of S3 archives
- post-processing exported media files into searchable transcript data

Do not use `scribe` for:
- ingesting live in-meeting media streams
- bots that join a meeting as a participant and record raw media

For those, use:
- [../../rtms/SKILL.md](../../rtms/SKILL.md) for live media streams
- [../../meeting-sdk/linux/SKILL.md](../../meeting-sdk/linux/SKILL.md) for visible meeting bots
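
These routing rules can be sketched as a lookup table. The `Workload` enum, its member names, and `pick_skill` are hypothetical names introduced for illustration; only the mapping from workload to skill comes from the lists above.

```python
from enum import Enum, auto


class Workload(Enum):
    """Hypothetical labels for the workloads listed in this section."""

    UPLOADED_FILE = auto()
    S3_ARCHIVE = auto()
    EXPORTED_MEDIA = auto()
    LIVE_STREAM = auto()
    MEETING_BOT = auto()


# Media at rest goes to Scribe; live workloads go to a different skill.
SKILL_FOR_WORKLOAD = {
    Workload.UPLOADED_FILE: "scribe",
    Workload.S3_ARCHIVE: "scribe",
    Workload.EXPORTED_MEDIA: "scribe",
    Workload.LIVE_STREAM: "rtms",
    Workload.MEETING_BOT: "meeting-sdk/linux",
}


def pick_skill(workload: Workload) -> str:
    """Return the skill directory that fits the workload (hypothetical helper)."""
    return SKILL_FOR_WORKLOAD[workload]
```

The deciding question is whether the media already exists as a file. If it is still being produced by a running meeting, Scribe is the wrong entry point.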

## Minimal Flow

```text
input file or storage prefix
  -> generate Build JWT
  -> choose fast mode or batch mode
  -> submit Scribe request
  -> receive transcript JSON or batch job state
  -> persist transcript output
```

## Typical Variants

1. Fast mode
   - one short file
   - the caller needs the transcript in the immediate response
   - `POST /aiservices/scribe/transcribe`

2. Batch mode
   - long recordings or many files
   - `POST /aiservices/scribe/jobs`
   - monitor job state by polling or through webhook notifications

3. Zoom recording re-transcription
   - use the REST API to download or export recording files
   - feed those files into Scribe to re-transcribe them with your own settings
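
One way to combine these variants is sketched below: pick the endpoint, build the request, and poll a batch job until it settles. The two endpoint paths come from this page, and the base URL and bearer authentication come from the Scribe skill. The ten-minute cutoff for a "short" file and all function names are the sketch's own choices for illustration.

```python
import time
import urllib.request
from typing import Callable, Collection, Sequence

BASE_URL = "https://api.zoom.us/v2"
FAST_PATH = "/aiservices/scribe/transcribe"
BATCH_PATH = "/aiservices/scribe/jobs"
FAST_MODE_MAX_SECONDS = 600  # hypothetical cutoff, not a documented limit


def choose_path(durations: Sequence[float]) -> str:
    """Use fast mode for one short file and batch mode for everything else."""
    if not durations:
        raise ValueError("at least one input file is required")
    if len(durations) == 1 and durations[0] <= FAST_MODE_MAX_SECONDS:
        return FAST_PATH
    return BATCH_PATH


def build_request(
    path: str, token: str, body: bytes, content_type: str
) -> urllib.request.Request:
    """Build, but do not send, the POST request for the chosen endpoint."""
    return urllib.request.Request(
        BASE_URL + path,
        data=body,
        headers={
            "Authorization": f"Bearer {token}",
            "Content-Type": content_type,
        },
        method="POST",
    )


def wait_for_job(
    fetch_state: Callable[[], str],
    terminal_states: Collection[str],
    interval_seconds: float = 15,
    max_attempts: int = 240,
    sleep: Callable[[float], None] = time.sleep,
) -> str:
    """Call fetch_state until it reports a terminal state or attempts run out."""
    for _ in range(max_attempts):
        state = fetch_state()
        if state in terminal_states:
            return state
        sleep(interval_seconds)
    raise TimeoutError("batch job did not reach a terminal state")
```

`wait_for_job` takes `fetch_state` as a callback, which can read the job state from `GET /aiservices/scribe/jobs/{jobId}`. Re-transcribing Zoom recordings needs no separate path: once the files are downloaded, they go through the same fast or batch choice.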

## Common Failure Points

- wrong credential type (sending a standard OAuth token where Scribe expects a Build JWT)
- choosing RTMS, which handles live media streams, for offline archive transcription
- S3 credentials that have expired by the time a batch job uses them
- verifying webhook signatures against parsed JSON instead of the raw request body
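
The webhook failure happens because parsing and re-serializing JSON can change whitespace or escaping, so the bytes no longer match what the sender signed. The minimal sketch below verifies the raw bytes before any parsing. It follows the format in the webhooks skill: HMAC-SHA256 over a `v0:{timestamp}:{body}` message and a hex digest with a `v0=` prefix. The function names are the sketch's own.

```python
import hashlib
import hmac
import json

SIGNATURE_PREFIX = "v0="


def expected_signature(secret: str, timestamp: str, raw_body: bytes) -> str:
    """Compute the signature over the untouched request bytes."""
    # The signed message is "v0:{timestamp}:{body}".
    message = b"v0:" + timestamp.encode("utf-8") + b":" + raw_body
    digest = hmac.new(secret.encode("utf-8"), message, hashlib.sha256).hexdigest()
    return SIGNATURE_PREFIX + digest


def parse_verified_event(
    secret: str,
    timestamp: str,
    signature: str,
    raw_body: bytes,
) -> dict:
    """Verify first, then parse. Raises ValueError on any failed check."""
    expected = expected_signature(secret, timestamp, raw_body)
    # compare_digest avoids leaking the match length through timing.
    if not hmac.compare_digest(expected.encode("utf-8"), signature.encode("utf-8")):
        raise ValueError("invalid webhook signature")

    return json.loads(raw_body)
```

Capture `raw_body` before any JSON middleware consumes the request stream.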
