# SDK Size Optimization

Reduce mobile app binary size when integrating Zoom Meeting SDK or Video SDK on iOS and Android.

## Overview

Zoom SDKs add tens of megabytes to a mobile app. This guide covers **Zoom-recommended techniques**, drawn from the official developer forum and blog, for minimizing the impact on your app's download size.

## Skills Needed

- **zoom-meeting-sdk** (iOS, Android)
- **zoom-video-sdk** (iOS, Android)

## SDK Size Reference

### Meeting SDK

| Platform | Configuration | Size |
|----------|---------------|------|
| iOS | Universal (all architectures) | ~107 MB |
| Android | arm64-v8a + armeabi-v7a | ~97-108 MB |
| Android | arm64-v8a only | ~71 MB |
| Android | armeabi-v7a only | ~47 MB |

### Video SDK

| Platform | Size |
|----------|------|
| iOS/Android | ~75 MB |

---

## Android: Zoom-Recommended Methods

### 1. ABI Filtering (Official Recommendation)

This is the **primary method recommended by Zoom** to reduce APK size. It packages native libraries only for the CPU architectures (ABIs) you list and drops the rest.

```gradle
// build.gradle (app module)
android {
    defaultConfig {
        ndk {
            // Option 1: 64-bit ARM only (modern devices, smaller than shipping both ABIs)
            abiFilters 'arm64-v8a'

            // Option 2: 64-bit and 32-bit ARM (broader device support, larger APK)
            // abiFilters 'arm64-v8a', 'armeabi-v7a'
        }
    }
}
```
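
To confirm the filter took effect, you can inspect the built APK, which is a ZIP archive that stores native libraries under `lib/<abi>/`. The following is a minimal sketch of such a check; the helper names `native_size_by_abi` and `unexpected_abis` are hypothetical and not part of any Zoom or Android tooling.

```python
import zipfile
from collections import defaultdict


def native_size_by_abi(apk):
    """Hypothetical helper: map each ABI to the stored bytes of its .so files."""
    sizes = defaultdict(int)
    with zipfile.ZipFile(apk) as archive:  # accepts a path or a file object
        for entry in archive.infolist():
            parts = entry.filename.split("/")
            # Only count entries shaped like lib/<abi>/<name>.so
            if len(parts) == 3 and parts[0] == "lib" and parts[2].endswith(".so"):
                sizes[parts[1]] += entry.compress_size
    return dict(sizes)


def unexpected_abis(apk, allowed):
    """Hypothetical helper: list ABIs in the APK that are not in `allowed`."""
    return sorted(set(native_size_by_abi(apk)) - set(allowed))
```

With Option 1, `unexpected_abis(path_to_apk, ["arm64-v8a"])` should return an empty list; any ABI it reports was packaged despite the filter.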

**Size Impact (from Zoom Dev Forum):**

| Configuration | APK Size |
|---------------|----------|
| No Zoom SDK | ~11 MB |
| arm64-v8a + armeabi-v7a | ~97 MB |
| **arm64-v8a only** | **~71 MB** |
| armeabi-v7a only | ~47 MB |

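**Note:** Most modern Android devices (2017+) use `arm64-v8a`. Include `armeabi-v7a` only if you need to support older 32-bit devices. Although `armeabi-v7a` alone produces the smallest APK, Google Play requires apps with native code to include 64-bit libraries.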

### 2. Android App Bundle (AAB)

Use Android App Bundles for Play Store distribution. Google Play automatically generates device-specific APKs:

```gradle
android {
    bundle {
        abi {
            // Generate a separate APK split per ABI (enabled by default)
            enableSplit = true
        }
    }
}
```

Users download only the native libraries matching their device's architecture, so you can keep both ARM ABIs in the bundle without adding the second one to each user's download.
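
The per-device effect can be approximated from the bundle itself. This sketch assumes a single `base` module with native libraries under `base/lib/<abi>/`, and it ignores density and language splits, so it is only a rough estimate. The function `estimate_download` is a hypothetical helper, not Google Play's actual delivery logic.

```python
import zipfile


def estimate_download(aab, device_abis):
    """Hypothetical helper: return (chosen ABI, estimated bytes) for one device.

    device_abis is ordered most-preferred first, like Build.SUPPORTED_ABIS.
    """
    shared = 0
    per_abi = {}
    with zipfile.ZipFile(aab) as archive:
        for entry in archive.infolist():
            parts = entry.filename.split("/")
            # Assumption: only the base module is delivered at install time
            if entry.is_dir() or parts[0] != "base":
                continue
            if len(parts) == 4 and parts[1] == "lib":
                abi = parts[2]
                per_abi[abi] = per_abi.get(abi, 0) + entry.compress_size
            else:
                shared += entry.compress_size
    # The device gets shared content plus the first ABI it supports
    for abi in device_abis:
        if abi in per_abi:
            return abi, shared + per_abi[abi]
    raise ValueError("bundle has no native libraries for this device")
```

For measured rather than estimated numbers, Google's `bundletool` provides a `get-size total` command that works on a generated APK set.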

---

## iOS: Zoom-Recommended Methods

### App Store App Thinning (Automatic)

The App Store applies App Thinning automatically:

- Delivers only the architecture slice needed for each device
- Requires no manual configuration
- Applies to any build distributed through the App Store

**Verify in Xcode:**
Window → Organizer → Archives → App Thinning Report
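
The report is plain text, so the per-variant download size can be extracted with a short script. This is a sketch that assumes each variant has a `Variant: <name>` line followed by an `App size: <n> MB compressed, ...` line; check that layout against your own report. The helper name `compressed_mb_by_variant` is hypothetical.

```python
import re

# Assumption: these two line formats match your Xcode version's report
VARIANT = re.compile(r"^Variant: (.+)$")
APP_SIZE = re.compile(r"^App size: ([\d.]+) (KB|MB|GB) compressed")
TO_MB = {"KB": 1e-3, "MB": 1.0, "GB": 1e3}  # decimal units


def compressed_mb_by_variant(report_text):
    """Hypothetical helper: map each variant name to its compressed size in MB."""
    sizes = {}
    variant = None
    for raw_line in report_text.splitlines():
        line = raw_line.strip()
        if match := VARIANT.match(line):
            variant = match.group(1)  # remember which variant we are inside
        elif variant and (match := APP_SIZE.match(line)):
            sizes[variant] = float(match.group(1)) * TO_MB[match.group(2)]
    return sizes
```

Comparing the largest variant with and without the SDK gives a more realistic download cost than the ~107 MB universal figure.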

---

## What Does NOT Work

Zoom has confirmed the following approaches are **NOT supported**:

### No Feature/Module Exclusion

From Zoom Developer Forum (August 2024):
> "There are **no new updates regarding reducing size of SDK**"

- You cannot remove the virtual background module
- You cannot remove the screen sharing module
- You cannot exclude any other bundled feature
- All features are compiled together

### No Dynamic Feature Module Support

Zoom has confirmed that it does **NOT support** Android Dynamic Feature Modules:

- Resource linking errors occur
- `Resources$NotFoundException` is thrown at runtime
- Community workarounds are unsupported and may break

### ProGuard/R8 Not Fully Supported

**Warning:** ProGuard/R8 causes crashes with Zoom SDK, even with Zoom's provided rules. Users report runtime crashes. Use at your own risk.

### Bitcode Not Supported (iOS)

Zoom SDK does **NOT** support iOS Bitcode due to internal dependencies. However, Bitcode is no longer required by Apple (Xcode 15+).

---

## Alternative Approaches

If SDK size is prohibitive for your use case:

### 1. Web SDK in WebView

Load the Web SDK in a native WebView instead of using the native SDK:

```swift
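// iOS: import at file scope; the remaining lines run inside a UIViewController
import WebKit

let webView = WKWebView(frame: view.bounds)
view.addSubview(webView) // the web view is not visible until it is added
webView.load(URLRequest(url: URL(string: "https://your-app.com/zoom-meeting")!))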
```

```kotlin
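// Android: webView is an android.webkit.WebView from your layout
webView.settings.javaScriptEnabled = true // JavaScript is disabled by default
webView.loadUrl("https://your-app.com/zoom-meeting")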
```

**Trade-offs:**
- No native SDK size impact
- Reduced native feature access
- Requires WebView setup and web hosting

### 2. Deep Link to Zoom App

Open meetings in the native Zoom app instead of embedding:

```swift
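// iOS (requires import UIKit)
if let url = URL(string: "zoomus://zoom.us/join?confno=\(meetingNumber)") {
    UIApplication.shared.open(url) { opened in
        // opened is false when no installed app handles zoomus://
        if !opened { print("Zoom app is not installed") }
    }
}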
```

```kotlin
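// Android (imports: android.content.Intent, android.content.ActivityNotFoundException, android.net.Uri)
val intent = Intent(Intent.ACTION_VIEW, Uri.parse("zoomus://zoom.us/join?confno=$meetingNumber"))
try {
    startActivity(intent)
} catch (e: ActivityNotFoundException) {
    // No installed app handles zoomus://, so prompt the user to install Zoom
}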
```

**Trade-offs:**
- Zero SDK size impact
- Requires Zoom app to be installed
- Less integrated user experience
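
Both snippets interpolate `meetingNumber` directly, but users may paste numbers with spaces or dashes. One option, sketched here under the assumption that a backend builds the link for both platforms, is to normalize the number first. The function `zoom_join_link` is hypothetical; only the `zoomus://zoom.us/join?confno=` format comes from the snippets above.

```python
from urllib.parse import urlencode


def zoom_join_link(raw_meeting_number):
    """Hypothetical helper: build a zoomus:// join link from user input."""
    # Strip separators that may appear in a pasted meeting number
    digits = raw_meeting_number.replace(" ", "").replace("-", "")
    # Assumption: a valid meeting number consists only of ASCII digits
    if not (digits.isascii() and digits.isdigit()):
        raise ValueError("meeting number must contain only digits")
    return "zoomus://zoom.us/join?" + urlencode({"confno": digits})


# Placeholder meeting number
print(zoom_join_link("123 4567 8901"))  # zoomus://zoom.us/join?confno=12345678901
```

Rejecting non-digit input also prevents extra query parameters from being injected into the link.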

---

## Summary

| Platform | Recommended Method | Expected Savings |
|----------|-------------------|------------------|
| **Android** | `abiFilters 'arm64-v8a'` | ~26 MB vs. both ARM ABIs (~97 MB to ~71 MB) |
| **Android** | App Bundle (AAB) | Automatic per-device |
| **iOS** | App Thinning (automatic) | Automatic per-device |

**Key Limitation:** Zoom does not currently offer modular SDK downloads or feature exclusion; the SDK ships with all features bundled together.

---

## Resources

- **Zoom Blog - Reduce APK Size**: https://developers.zoom.us/blog/reduce-apk-size-zoom-meeting-sdk-android/
- **Zoom Developer Forum - SDK Size Discussion**: https://devforum.zoom.us/t/reducing-the-size-of-the-zoom-meeting-sdk-ios-android/94302
- **Android ABI Management**: https://developer.android.com/ndk/guides/abis
