# SDK Wrappers and GUI Integration

Building custom language wrappers and GUI applications with Zoom Meeting/Video SDKs.

## Overview

The native Zoom SDKs are written in C++. Calling them from another language (such as C#) requires a wrapper, while C++ GUI frameworks (Qt, GTK) can integrate with them directly.

| Platform | Wrapper/Integration | Use Case |
|----------|---------------------|----------|
| Windows | C++/CLI → C# | WPF, WinForms, .NET apps |
| Linux | Native C++ | Qt, GTK desktop apps |
| Linux | Direct C++ | Headless bots, server-side |

## Windows: C++/CLI Wrapper for C#/.NET

### Architecture

```
┌─────────────────────────────────────────────────────────────┐
│  C# Application Layer (WPF / WinForms / .NET)              │
│  - UI controls, business logic                              │
│  - Uses managed ZOOM_SDK_DOTNET_WRAP namespace             │
└─────────────────────────────────────────────────────────────┘
                          ↕ Managed/Unmanaged Boundary
┌─────────────────────────────────────────────────────────────┐
│  C++/CLI Wrapper Layer (zoom_sdk_dotnet_wrap.dll)          │
│  - Managed ref classes with ^ handles                       │
│  - Native C++ classes calling SDK                           │
│  - Event bridging: std::bind → C# delegates                │
└─────────────────────────────────────────────────────────────┘
                          ↕ Native C++ Interface
┌─────────────────────────────────────────────────────────────┐
│  Native Zoom SDK (videosdk.dll / sdk.dll)                  │
│  - Loaded dynamically via sdk_dll_path                      │
└─────────────────────────────────────────────────────────────┘
```

### Why C++/CLI (Not P/Invoke)?

| Aspect | P/Invoke | C++/CLI |
|--------|----------|---------|
| Complex C++ objects | ❌ Difficult | ✅ Native support |
| Callbacks/delegates | ❌ Manual marshaling | ✅ Automatic bridging |
| Object lifetime | ❌ Manual GC pinning | ✅ Automatic handling |
| std::function patterns | ❌ Not supported | ✅ Works with std::bind |
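
P/Invoke can only call flat C functions, so a C++ object API first has to be flattened by hand. The following is a minimal sketch of that extra layer; `Session`, `SessionHandle`, `StatusCallback`, and the `shim_*` functions are hypothetical names, not Zoom SDK APIs.

```cpp
#include <cassert>
#include <string>

extern "C" {
typedef void* SessionHandle;  // Hypothetical opaque handle (IntPtr on the C# side)
typedef void (*StatusCallback)(void* userData, const char* status);
}

// Hypothetical stand-in for a C++ SDK object; not a Zoom type.
class Session {
public:
    void setCallback(StatusCallback fn, void* userData) {
        m_fn = fn;
        m_userData = userData;
    }

    bool join(const std::string& name) {
        if (name.empty()) return false;
        if (m_fn) m_fn(m_userData, "Joined");
        return true;
    }

private:
    StatusCallback m_fn = nullptr;
    void* m_userData = nullptr;
};

// One C function per method; a Windows DLL would also need to export these.
extern "C" {
SessionHandle shim_create() { return new Session(); }

void shim_destroy(SessionHandle h) { delete static_cast<Session*>(h); }

void shim_set_callback(SessionHandle h, StatusCallback cb, void* userData) {
    assert(h != nullptr);
    static_cast<Session*>(h)->setCallback(cb, userData);
}

// Returns 1 on success and 0 on failure (int marshals more predictably than bool).
int shim_join(SessionHandle h, const char* name) {
    assert(h != nullptr);
    return static_cast<Session*>(h)->join(name ? name : "") ? 1 : 0;
}
}
```

Every method and callback needs a shim like this, and the C# side must keep each delegate alive for as long as native code may call it. C++/CLI avoids the shim because the wrapper can call C++ methods directly.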

### Project Structure

```
videosdk-windows-dotnet-quickstart/
├── ZoomVideoSDK.CSharp.sln          # Visual Studio solution
├── config.json                       # Runtime configuration
├── sdk/                              # Zoom SDK files
│   └── x64/
│       ├── h/                        # C++ headers
│       ├── lib/                      # Static libraries (.lib)
│       └── bin/                      # Runtime DLLs (.dll)
├── ZoomVideoSDK.Wrapper/             # C++/CLI wrapper project
│   ├── ZoomVideoSDK.Wrapper.vcxproj  # CLRSupport=true
│   ├── ZoomSDKManager.h              # Managed wrapper class
│   └── ZoomSDKManager.cpp
├── ZoomVideoSDK.WinForms/            # C# WinForms app
│   ├── MainForm.cs
│   └── ZoomSDKInterop.cs
└── ZoomVideoSDK.WPF/                 # C# WPF app
    ├── MainWindow.xaml
    └── MainWindow.xaml.cs
```

### C++/CLI Wrapper Implementation

**Project Configuration (.vcxproj)**:
```xml
<PropertyGroup>
  <ConfigurationType>DynamicLibrary</ConfigurationType>
  <CLRSupport>true</CLRSupport>  <!-- Enable C++/CLI -->
  <CharacterSet>Unicode</CharacterSet>
</PropertyGroup>
```

**Wrapper Class (C++/CLI)**:
```cpp
// ZoomSDKManager.h
#pragma once

using namespace System;

namespace ZoomVideoSDK {
    namespace Wrapper {
        
        // Managed delegate (callable from C#)
        public delegate void SessionStatusChangedHandler(String^ status, String^ message);
        
        // Managed wrapper class
        public ref class ZoomSDKManager sealed {
        public:
            static property ZoomSDKManager^ Instance {
                ZoomSDKManager^ get() { return m_Instance; }
            }
            
            bool Initialize(String^ sdkDllPath);
            bool JoinSession(String^ sessionName, String^ token, String^ userName);
            void LeaveSession();
            
            // Events exposed to C#
            event SessionStatusChangedHandler^ SessionStatusChanged;
            
        private:
            static ZoomSDKManager^ m_Instance = gcnew ZoomSDKManager;
            
            // Bridge to invoke C# events from native callbacks
            void OnSessionStatusChanged(String^ status, String^ message) {
                SessionStatusChanged(status, message);
            }
        };
    }
}
```

**Callback Bridging Pattern**:
```cpp
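#include <functional>
#include "ZoomSDKManager.h"

using namespace ZoomVideoSDK::Wrapper;

// Native C++ handler class. It calls managed code, so it must be compiled with /clr.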
class NativeEventHandler {
public:
    static NativeEventHandler& GetInst() {
        static NativeEventHandler inst;
        return inst;
    }
    
    void onSessionJoin() {
        // Forward to managed wrapper using QMetaObject pattern
        ZoomSDKManager::Instance->OnSessionStatusChanged("Joined", "Session joined successfully");
    }
};

// Binding native callbacks to handler
void ZoomSDKManager::BindEvents() {
    // Use std::bind to connect native callbacks
    ZOOM_SDK::GetSessionService().m_cbonSessionJoin = 
        std::bind(&NativeEventHandler::onSessionJoin, &NativeEventHandler::GetInst());
}
```
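
The native half of this pattern can be exercised without the CLR. Below is a minimal sketch in standard C++, assuming the native layer exposes callbacks as `std::function` members; `MockSessionService`, `EventBridge`, and the error callback are hypothetical. It also shows `std::placeholders` for a callback that carries an argument.

```cpp
#include <cassert>
#include <functional>
#include <string>
#include <utility>

// Hypothetical stand-in for the native service that owns the callback slots.
struct MockSessionService {
    std::function<void()> onSessionJoin;
    std::function<void(int)> onError;
};

// Hypothetical bridge: turns typed native callbacks into (status, message) pairs.
class EventBridge {
public:
    using StatusSink = std::function<void(const std::string&, const std::string&)>;

    explicit EventBridge(StatusSink sink) : m_sink(std::move(sink)) { assert(m_sink); }

    void attach(MockSessionService& svc) {
        svc.onSessionJoin = std::bind(&EventBridge::handleJoin, this);
        // _1 forwards the callback's first argument (the error code).
        svc.onError = std::bind(&EventBridge::handleError, this, std::placeholders::_1);
    }

    // The slots hold a raw `this`, so clear them before the bridge is destroyed.
    static void detach(MockSessionService& svc) {
        svc.onSessionJoin = nullptr;
        svc.onError = nullptr;
    }

private:
    void handleJoin() { m_sink("Joined", "Session joined successfully"); }
    void handleError(int code) { m_sink("Error", "code " + std::to_string(code)); }

    StatusSink m_sink;
};
```

In the C++/CLI wrapper, the sink's role is played by `OnSessionStatusChanged`, and a singleton handler keeps the bound pointer valid until static destruction.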

### C# Application Usage

**WPF Example**:
```csharp
using ZoomVideoSDK.Wrapper;

public partial class MainWindow : Window
{
    private ZoomSDKManager _sdk;
    
    public MainWindow()
    {
        InitializeComponent();
        
        _sdk = ZoomSDKManager.Instance;
        _sdk.SessionStatusChanged += OnSessionStatusChanged;
    }
    
    private void JoinButton_Click(object sender, RoutedEventArgs e)
    {
        bool initialized = _sdk.Initialize(@".\sdk\x64\bin");
        if (initialized)
        {
            _sdk.JoinSession(
                sessionName: SessionNameTextBox.Text,
                token: JwtTokenTextBox.Text,
                userName: UserNameTextBox.Text
            );
        }
    }
    
    private void OnSessionStatusChanged(string status, string message)
    {
        // Must invoke on UI thread
        Dispatcher.Invoke(() => {
            StatusLabel.Content = $"{status}: {message}";
        });
    }
}
```

**WinForms Example**:
```csharp
public partial class MainForm : Form
{
    private ZoomSDKManager _sdk;
    
    private void OnSessionStatusChanged(string status, string message)
    {
        // Must invoke on UI thread
        this.Invoke((MethodInvoker)delegate {
            statusLabel.Text = $"{status}: {message}";
        });
    }
}
```

### Build Configuration

**DLL Dependencies**:
```
C# App (managed)
    ↓ references
ZoomVideoSDK.Wrapper.dll (C++/CLI mixed-mode)
    ↓ loads dynamically at runtime
videosdk.dll + dependencies (native)
```

**Post-Build Events**:
```batch
REM Copy SDK DLLs to output directory
xcopy /Y "$(SolutionDir)sdk\x64\bin\*.dll" "$(OutDir)"
```

---

## Linux: Qt GUI Integration

### Architecture

```
┌─────────────────────────────────────────────────────────────┐
│  Qt Application (C++)                                       │
│  - Qt Widgets / QML                                         │
│  - Signals/Slots for event handling                         │
└─────────────────────────────────────────────────────────────┘
                          ↕ Direct C++ calls
┌─────────────────────────────────────────────────────────────┐
│  Native Zoom SDK (libvideosdk.so)                          │
│  - Video/Audio processing                                   │
│  - Network communication                                    │
└─────────────────────────────────────────────────────────────┘
```

### Project Structure

```
videosdk-linux-qt-quickstart/
├── README.md
├── run_qt_demo.sh                    # Run script
├── src/
│   ├── CMakeLists.txt                # Qt6/Qt5 build config
│   ├── config.json                   # Session config
│   ├── bin/                          # Build output
│   │   └── VideoSDKQtDemo
│   ├── include/                      # SDK headers
│   ├── lib/                          # SDK libraries
│   └── Source Files:
│       ├── zoom_v-sdk_linux_bot_qt.cpp   # Main entry
│       ├── QtMainWindow.h/cpp            # Main window
│       ├── QtVideoWidget.h/cpp           # Video display
│       ├── QtVideoRenderer.h/cpp         # YUV→RGB rendering
│       ├── QtPreviewVideoHandler.h/cpp   # Self video
│       └── QtRemoteVideoHandler.h/cpp    # Remote video
```

### Qt Video Rendering

```cpp
// QtVideoWidget.h
#pragma once
#include <QImage>
#include <QMutex>
#include <QWidget>

class QtVideoWidget : public QWidget {
    Q_OBJECT
    
public:
    explicit QtVideoWidget(QWidget* parent = nullptr);
    void updateFrame(const QImage& frame);
    
protected:
    void paintEvent(QPaintEvent* event) override;
    
private:
    QImage m_currentFrame;
    QMutex m_mutex;
};

// QtVideoWidget.cpp
void QtVideoWidget::updateFrame(const QImage& frame) {
    QMutexLocker lock(&m_mutex);
    m_currentFrame = frame;
    update();  // Trigger repaint
}

void QtVideoWidget::paintEvent(QPaintEvent* event) {
    QPainter painter(this);
    QMutexLocker lock(&m_mutex);
    
    if (!m_currentFrame.isNull()) {
        // Scale to fit with aspect ratio
        QImage scaled = m_currentFrame.scaled(
            size(), Qt::KeepAspectRatio, Qt::SmoothTransformation);
        
        // Center the image
        int x = (width() - scaled.width()) / 2;
        int y = (height() - scaled.height()) / 2;
        painter.drawImage(x, y, scaled);
    }
}
```
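
The scale-and-center step in `paintEvent` reduces to a small amount of integer arithmetic. This is a minimal sketch of that letterbox calculation without Qt; `Rect` and `fitAndCenter` are hypothetical names, and Qt's own rounding may differ by a pixel.

```cpp
#include <cassert>
#include <cstdint>

// Hypothetical result type: top-left corner plus size, in widget pixels.
struct Rect {
    int x, y, width, height;
};

// Largest rectangle with the source aspect ratio that fits the target, centered.
Rect fitAndCenter(int srcW, int srcH, int dstW, int dstH) {
    assert(srcW > 0 && srcH > 0);

    // Width the frame would have if scaled to the full target height.
    const std::int64_t widthAtFullHeight = static_cast<std::int64_t>(dstH) * srcW / srcH;

    int w = dstW;
    int h = dstH;
    if (widthAtFullHeight <= dstW) {
        w = static_cast<int>(widthAtFullHeight);  // Bars on the left and right
    } else {
        h = static_cast<int>(static_cast<std::int64_t>(dstW) * srcH / srcW);  // Bars above and below
    }
    return {(dstW - w) / 2, (dstH - h) / 2, w, h};
}
```

For a 1280x720 frame in an 800x600 widget this yields an 800x450 area at offset (0, 75). Passing such a rectangle to `QPainter::drawImage(const QRect&, const QImage&)` avoids building a scaled `QImage` copy on each repaint.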

### YUV to RGB Conversion

```cpp
// QtVideoRenderer.cpp
QImage convertYUV420ToRGB(const unsigned char* yuvData, int width, int height) {
    QImage image(width, height, QImage::Format_RGB888);
    
    const unsigned char* yPlane = yuvData;
    const unsigned char* uPlane = yuvData + width * height;
    const unsigned char* vPlane = uPlane + (width * height / 4);
    
    for (int y = 0; y < height; y++) {
        for (int x = 0; x < width; x++) {
            int yIndex = y * width + x;
            int uvIndex = (y / 2) * (width / 2) + (x / 2);
            
            int Y = yPlane[yIndex];
            int U = uPlane[uvIndex] - 128;
            int V = vPlane[uvIndex] - 128;
            
            // ITU-R BT.601 conversion
            int R = qBound(0, (int)(Y + 1.402 * V), 255);
            int G = qBound(0, (int)(Y - 0.344 * U - 0.714 * V), 255);
            int B = qBound(0, (int)(Y + 1.772 * U), 255);
            
            image.setPixel(x, y, qRgb(R, G, B));
        }
    }
    
    return image;
}
```
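
The coefficients above treat luma as full range (0 to 255). If frames arrive in limited range (luma 16 to 235), blacks look gray and whites look dim. The following is a minimal sketch of the common fixed-point limited-range BT.601 variant with explicit plane pointers and strides; `i420LimitedToRgb` is a hypothetical helper, and which range your frames use is something to confirm for your SDK version.

```cpp
#include <algorithm>
#include <cassert>
#include <cstddef>
#include <cstdint>
#include <vector>

// Clamps an 8.8 fixed-point value, then drops the fractional byte.
static std::uint8_t toByte(int fixed) {
    return static_cast<std::uint8_t>(std::min(std::max(fixed, 0), 65535) >> 8);
}

// Hypothetical helper. Assumes limited-range BT.601 input and that U and V
// share one stride. Returns tightly packed RGB (3 bytes per pixel).
std::vector<std::uint8_t> i420LimitedToRgb(const std::uint8_t* yPlane, int yStride,
                                           const std::uint8_t* uPlane,
                                           const std::uint8_t* vPlane, int uvStride,
                                           int width, int height) {
    assert(yStride >= width && uvStride >= (width + 1) / 2);

    std::vector<std::uint8_t> rgb(static_cast<std::size_t>(width) * height * 3);
    std::size_t out = 0;
    for (int y = 0; y < height; ++y) {
        for (int x = 0; x < width; ++x) {
            const int uv = (y / 2) * uvStride + x / 2;
            const int c = 298 * (yPlane[y * yStride + x] - 16);  // Expand luma range
            const int d = uPlane[uv] - 128;
            const int e = vPlane[uv] - 128;

            // The +128 rounds to nearest before the shift in toByte.
            rgb[out++] = toByte(c + 409 * e + 128);
            rgb[out++] = toByte(c - 100 * d - 208 * e + 128);
            rgb[out++] = toByte(c + 516 * d + 128);
        }
    }
    return rgb;
}
```

With neutral chroma (128), luma 16 maps to black and luma 235 maps to white. Separate strides keep the code correct when rows are padded.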

### Qt Event Threading

```cpp
// Invoke SDK callbacks on Qt main thread
class VideoCallback : public IZoomVideoSDKRawDataPipeDelegate {
public:
    void onRawDataFrameReceived(YUVRawDataI420* data) override {
        QImage frame = convertYUV420ToRGB(data->getBuffer(), 
                                           data->getWidth(), 
                                           data->getHeight());
        
        // Thread-safe UI update using Qt's event system
        QMetaObject::invokeMethod(m_videoWidget, [this, frame]() {
            m_videoWidget->updateFrame(frame);
        }, Qt::QueuedConnection);
    }
    
private:
    QtVideoWidget* m_videoWidget;
};
```
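
A queued call posts one event per frame, so frames can pile up if the GUI thread falls behind. One common alternative, not taken from the sample, is a single-slot mailbox that keeps only the newest frame and wakes the UI once per pending frame. This is a minimal sketch; `LatestFrameSlot` and its members are hypothetical.

```cpp
#include <cassert>
#include <cstddef>
#include <functional>
#include <mutex>
#include <utility>

// Hypothetical helper. Assumes Frame is default-constructible and movable.
template <typename Frame>
class LatestFrameSlot {
public:
    explicit LatestFrameSlot(std::function<void()> wakeUi) : m_wakeUi(std::move(wakeUi)) {
        assert(m_wakeUi);
    }

    // Producer side: overwrites any frame the UI has not taken yet.
    void publish(Frame frame) {
        bool wasEmpty;
        {
            std::lock_guard<std::mutex> lock(m_mutex);
            wasEmpty = !m_full;
            if (m_full) ++m_dropped;
            m_frame = std::move(frame);
            m_full = true;
        }
        if (wasEmpty) m_wakeUi();  // Called outside the lock
    }

    // UI side: returns false when no frame is pending.
    bool take(Frame& out) {
        std::lock_guard<std::mutex> lock(m_mutex);
        if (!m_full) return false;
        out = std::move(m_frame);
        m_full = false;
        return true;
    }

    std::size_t dropped() const {
        std::lock_guard<std::mutex> lock(m_mutex);
        return m_dropped;
    }

private:
    std::function<void()> m_wakeUi;
    mutable std::mutex m_mutex;
    Frame m_frame{};
    bool m_full = false;
    std::size_t m_dropped = 0;
};
```

In Qt, `wakeUi` could wrap a queued `QMetaObject::invokeMethod` call whose lambda calls `take()` and then `updateFrame()`.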

### Build with CMake

```cmake
cmake_minimum_required(VERSION 3.14)
project(VideoSDKQtDemo)

set(CMAKE_CXX_STANDARD 17)

# Find Qt
find_package(Qt6 COMPONENTS Core Widgets REQUIRED)
# Or: find_package(Qt5 COMPONENTS Core Widgets REQUIRED)

# Find ALSA for audio
find_package(ALSA REQUIRED)

# Source files
set(SOURCES
    zoom_v-sdk_linux_bot_qt.cpp
    QtMainWindow.cpp
    QtVideoWidget.cpp
    QtVideoRenderer.cpp
)

add_executable(VideoSDKQtDemo ${SOURCES})

target_link_libraries(VideoSDKQtDemo
    Qt6::Core Qt6::Widgets
    ${ALSA_LIBRARIES}
    ${CMAKE_SOURCE_DIR}/lib/libvideosdk.so
)
```

---

## Linux: GTK GUI Integration

### Architecture

```
┌─────────────────────────────────────────────────────────────┐
│  GTKmm Application (C++)                                    │
│  - GTK Widgets (Gtk::Window, Gtk::Box, etc.)               │
│  - Glib signals for event handling                          │
│  - SDL2 for video rendering                                 │
└─────────────────────────────────────────────────────────────┘
                          ↕ Direct C++ calls
┌─────────────────────────────────────────────────────────────┐
│  Native Zoom SDK (libvideosdk.so)                          │
└─────────────────────────────────────────────────────────────┘
```

### Project Structure

```
videosdk-linux-gtk-quickstart/
├── README.md
├── src/
│   ├── CMakeLists.txt
│   ├── config.json
│   ├── bin/
│   │   └── SkeletonDemo
│   └── Source Files:
│       ├── zoom_v-sdk_linux_bot.cpp     # Main entry + GTK UI
│       ├── VideoRenderer.h/cpp          # SDL2 video rendering
│       ├── VideoDisplayBridge.h/cpp     # SDK→Renderer bridge
│       ├── PreviewVideoHandler.h/cpp    # Self video
│       └── RemoteVideoRawDataHandler.h/cpp  # Remote video
```

### GTK Video Rendering (SDL2)

```cpp
// VideoRenderer.h
class VideoRenderer {
public:
    VideoRenderer(Gtk::Widget* container);
    ~VideoRenderer();
    
    void renderFrame(const unsigned char* yuvData, int width, int height);
    
private:
    SDL_Window* m_window;
    SDL_Renderer* m_renderer;
    SDL_Texture* m_texture;
};

// VideoRenderer.cpp
void VideoRenderer::renderFrame(const unsigned char* yuvData, int width, int height) {
    // Update YUV texture directly (SDL handles conversion)
    SDL_UpdateYUVTexture(m_texture, nullptr,
        yuvData,                           // Y plane
        width,                             // Y pitch
        yuvData + width * height,          // U plane
        width / 2,                         // U pitch
        yuvData + width * height * 5/4,    // V plane
        width / 2);                        // V pitch
    
    SDL_RenderClear(m_renderer);
    SDL_RenderCopy(m_renderer, m_texture, nullptr, nullptr);
    SDL_RenderPresent(m_renderer);
}
```
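
The `width * height * 5/4` offset is the Y plane plus one quarter-size U plane, which holds only for even dimensions. Below is a minimal sketch that computes the offsets explicitly, assuming a contiguous buffer with no row padding and the common convention that odd dimensions round the chroma size up; `I420Layout` and `computeI420Layout` are hypothetical names.

```cpp
#include <cassert>
#include <cstddef>

// Hypothetical description of a contiguous, unpadded I420 buffer.
struct I420Layout {
    std::size_t uOffset;    // Start of the U plane
    std::size_t vOffset;    // Start of the V plane
    std::size_t totalSize;  // Bytes in Y + U + V
    int yPitch;
    int uvPitch;
};

I420Layout computeI420Layout(int width, int height) {
    assert(width > 0 && height > 0);

    // Assumption: chroma dimensions round up for odd sizes.
    const int chromaW = (width + 1) / 2;
    const int chromaH = (height + 1) / 2;

    const std::size_t ySize = static_cast<std::size_t>(width) * height;
    const std::size_t chromaSize = static_cast<std::size_t>(chromaW) * chromaH;

    return {ySize, ySize + chromaSize, ySize + 2 * chromaSize, width, chromaW};
}
```

For 640x480 the V offset is 384000, matching the shortcut. For 5x3 it is 21, while the shortcut gives 18. Comparing `totalSize` with the reported buffer length is a cheap way to detect padding.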

### GTK Main Window

```cpp
// zoom_v-sdk_linux_bot.cpp
class MainWindow : public Gtk::Window {
public:
    MainWindow() {
        set_title("Zoom Video SDK Demo");
        set_default_size(1200, 800);
        
        // Create layout
        auto mainBox = Gtk::make_managed<Gtk::Box>(Gtk::ORIENTATION_VERTICAL);
        
        // Device selection
        m_cameraCombo = Gtk::make_managed<Gtk::ComboBoxText>();
        m_micCombo = Gtk::make_managed<Gtk::ComboBoxText>();
        m_speakerCombo = Gtk::make_managed<Gtk::ComboBoxText>();
        
        // Control buttons
        m_joinButton = Gtk::make_managed<Gtk::Button>("Join Session");
        m_leaveButton = Gtk::make_managed<Gtk::Button>("Leave Session");
        
        // Video areas (SDL embedded)
        m_selfVideoArea = Gtk::make_managed<Gtk::DrawingArea>();
        m_remoteVideoArea = Gtk::make_managed<Gtk::DrawingArea>();
        
        // Connect signals
        m_joinButton->signal_clicked().connect(
            sigc::mem_fun(*this, &MainWindow::on_join_clicked));
        
        add(*mainBox);
        show_all_children();
    }
    
private:
    void on_join_clicked() {
        // Initialize SDK and join session
        ZoomVideoSDKInitParams params;
        params.domain = "https://zoom.us";
        m_sdk->initialize(params);
        
        ZoomVideoSDKSessionContext context;
        context.sessionName = m_sessionEntry->get_text().c_str();
        context.token = m_tokenEntry->get_text().c_str();
        m_sdk->joinSession(context);
    }
};
```
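
The context fields set in `on_join_clicked` receive raw character pointers, so the strings behind them must outlive the `joinSession` call. One way to enforce that at compile time is an owning type that refuses to hand out pointers from a temporary. This is a minimal sketch; `SessionContextView` and `OwnedSessionParams` are hypothetical stand-ins, not SDK types.

```cpp
#include <cassert>
#include <string>
#include <utility>

// Hypothetical stand-in for an SDK struct with non-owning pointers.
struct SessionContextView {
    const char* sessionName;
    const char* token;
};

// Hypothetical owner that keeps the underlying strings alive.
class OwnedSessionParams {
public:
    OwnedSessionParams(std::string sessionName, std::string token)
        : m_sessionName(std::move(sessionName)), m_token(std::move(token)) {
        assert(!m_sessionName.empty());
    }

    // Pointers stay valid while this object is alive and unmodified.
    SessionContextView view() const& { return {m_sessionName.c_str(), m_token.c_str()}; }

    // Calling view() on a temporary would dangle, so it does not compile.
    SessionContextView view() const&& = delete;

private:
    std::string m_sessionName;
    std::string m_token;
};
```

If the SDK turns out to read the pointers after `joinSession` returns, store the owner as a window member rather than a local.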

### Build Dependencies

```bash
# Ubuntu/Debian
sudo apt install build-essential cmake
sudo apt install libgtkmm-3.0-dev libsdl2-dev
sudo apt install libasound2-dev libcurl4-openssl-dev
```

```cmake
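# CMakeLists.txt
cmake_minimum_required(VERSION 3.14)
project(SkeletonDemo)

find_package(PkgConfig REQUIRED)
pkg_check_modules(GTKMM REQUIRED gtkmm-3.0)
pkg_check_modules(SDL2 REQUIRED sdl2)
pkg_check_modules(ALSA REQUIRED alsa)

add_executable(SkeletonDemo zoom_v-sdk_linux_bot.cpp VideoRenderer.cpp
    VideoDisplayBridge.cpp PreviewVideoHandler.cpp RemoteVideoRawDataHandler.cpp)

# Assumes the SDK headers are in include/; adjust to your layout
target_include_directories(SkeletonDemo PRIVATE ${CMAKE_SOURCE_DIR}/include
    ${GTKMM_INCLUDE_DIRS} ${SDL2_INCLUDE_DIRS} ${ALSA_INCLUDE_DIRS})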

target_link_libraries(SkeletonDemo
    ${GTKMM_LIBRARIES}
    ${SDL2_LIBRARIES}
    ${ALSA_LIBRARIES}
    ${CMAKE_SOURCE_DIR}/lib/libvideosdk.so
)
```

---

## Comparison: Qt vs GTK

| Aspect | Qt | GTK |
|--------|----|----|
| Language | C++ (native) | C++ (gtkmm bindings over C) |
| Video Rendering | QPainter / QImage | SDL2 / Cairo |
| Threading | Signals/Slots + QMetaObject | GLib main loop + idle callbacks |
| Build System | CMake / qmake | CMake |
| Look & Feel | Platform-native | GTK theme |
| Learning Curve | Moderate | Moderate |
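
The idle-callback entry in the Threading row is GTK's counterpart to a queued `invokeMethod` call. Below is a minimal sketch of posting a one-shot task to the main loop. The idle function is passed in so the block builds without GLib; `SourceFn` and `IdleAddFn` are intended to mirror GLib's `GSourceFunc` and `g_idle_add`, and `postToMainLoop` is a hypothetical helper.

```cpp
#include <cassert>
#include <functional>
#include <memory>
#include <utility>

using SourceFn = int (*)(void*);                      // Same shape as GSourceFunc
using IdleAddFn = unsigned int (*)(SourceFn, void*);  // Same shape as g_idle_add

// Hypothetical helper: schedules `task` to run once on the main loop.
void postToMainLoop(IdleAddFn idleAdd, std::function<void()> task) {
    assert(idleAdd && task);

    // Move the task to the heap so it outlives the calling thread's stack frame.
    auto* heapTask = new std::function<void()>(std::move(task));

    idleAdd(
        [](void* data) -> int {
            // Reclaim ownership so the task is freed after it runs.
            std::unique_ptr<std::function<void()>> fn(static_cast<std::function<void()>*>(data));
            (*fn)();
            return 0;  // G_SOURCE_REMOVE: do not call again
        },
        heapTask);
}
```

In a gtkmm app, an SDK callback could call `postToMainLoop(g_idle_add, ...)` with a lambda that updates widgets. A task still pending when the loop exits is leaked; `g_idle_add_full` accepts a destroy notifier that runs when the source is removed.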

## Resources

### Sample Repositories

- **Windows C#**: [videosdk-windows-dotnet-desktop-framework-quickstart](https://github.com/tanchunsiong/videosdk-windows-dotnet-desktop-framework-quickstart)
- **Linux Qt**: [videosdk-linux-qt-quickstart](https://github.com/tanchunsiong/videosdk-linux-qt-quickstart)
- **Linux GTK**: [videosdk-linux-gtk-quickstart](https://github.com/tanchunsiong/videosdk-linux-gtk-quickstart)

### Official Documentation

- [Windows Meeting SDK](https://developers.zoom.us/docs/meeting-sdk/windows/)
- [Windows Video SDK](https://developers.zoom.us/docs/video-sdk/windows/)
- [Linux Video SDK](https://developers.zoom.us/docs/video-sdk/linux/)
