# Server-to-Server OAuth With Webhooks (Common Enterprise Pattern)

This pattern comes up repeatedly in common forum questions:

- "Can I use Server-to-Server OAuth with webhooks?"
- "How do I validate webhook requests?"
- "How do I automate meeting/user/report operations across the account?"

## Skills Needed

| Order | Skill | Purpose |
|------:|------|---------|
| 1 | **zoom-rest-api** | Make server-side API calls using S2S tokens |
| 2 | **zoom-oauth** | Correctly mint S2S access tokens (`account_credentials`) |
| 3 | **zoom-webhooks** | Receive events, handle URL validation, verify signatures |

## Architecture

1. Your backend requests an S2S access token and requests a new one before the current token expires (this grant does not issue a refresh token).
2. Your backend calls REST API endpoints to create/update resources.
3. Zoom calls your webhook endpoint when a subscribed event occurs (meeting, webinar, recording, etc.).
4. Your webhook handler verifies authenticity and enqueues async work.
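
A minimal sketch of step 1, assuming the token endpoint is `https://zoom.us/oauth/token`, that it accepts HTTP Basic client credentials plus an `account_id` form field, and that it returns `access_token` and `expires_in` (seconds). `build_token_request`, `send_request`, `TokenCache`, and the 60-second `skew` are hypothetical names and values chosen for illustration.

```python
import base64
import json
import time
import urllib.parse
import urllib.request

# Assumption: confirm the endpoint and field names against Zoom's OAuth docs.
TOKEN_URL = "https://zoom.us/oauth/token"


def build_token_request(account_id, client_id, client_secret):
    """Hypothetical helper: build the account_credentials token request."""
    body = urllib.parse.urlencode(
        {"grant_type": "account_credentials", "account_id": account_id}
    ).encode()
    basic = base64.b64encode(f"{client_id}:{client_secret}".encode()).decode()
    headers = {
        "Authorization": f"Basic {basic}",
        "Content-Type": "application/x-www-form-urlencoded",
    }
    return urllib.request.Request(TOKEN_URL, data=body, headers=headers, method="POST")


def send_request(request):
    """Hypothetical helper: send the request and decode the JSON response."""
    with urllib.request.urlopen(request, timeout=10) as response:
        return json.load(response)


class TokenCache:
    """Hypothetical cache: reuse a token until shortly before it expires."""

    def __init__(self, account_id, client_id, client_secret,
                 send=send_request, clock=time.monotonic, skew=60):
        self._credentials = (account_id, client_id, client_secret)
        self._send = send
        self._clock = clock
        self._skew = skew  # assumed safety margin, in seconds
        self._token = None
        self._renew_at = 0.0

    def get(self):
        # Mint a new token on first use or once the renewal time has passed.
        if self._token is None or self._clock() >= self._renew_at:
            data = self._send(build_token_request(*self._credentials))
            self._token = data["access_token"]
            self._renew_at = self._clock() + data["expires_in"] - self._skew
        return self._token
```

Calling `get()` before each REST call (step 2) avoids minting a token per request. The cache is per process and not thread-safe; multiple workers would need a lock or a shared store.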

## Key Clarifications

- **Webhooks do not "use" your S2S token**. Zoom pushes webhooks to your endpoint, and you verify each request by checking its signature with the webhook secret.
- REST API calls and webhook ingestion are separate authentication planes.
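
The split can be sketched as two functions that share no inputs. This assumes outbound calls use a bearer token, and that Zoom signs `v0:{timestamp}:{raw body}` with HMAC-SHA256, sending the timestamp in `x-zm-request-timestamp` and `v0=<hex digest>` in `x-zm-signature`; check the verification reference before relying on that format. Both function names are hypothetical.

```python
import hashlib
import hmac


def rest_headers(access_token: str) -> dict:
    """Hypothetical helper (outbound plane): you prove your identity to Zoom."""
    return {"Authorization": f"Bearer {access_token}"}


def verify_webhook(secret: str, timestamp: str, raw_body: bytes, signature: str) -> bool:
    """Hypothetical helper (inbound plane): Zoom proves its identity to you."""
    # Assumed message format: v0:{x-zm-request-timestamp}:{raw request body}
    message = b"v0:" + timestamp.encode() + b":" + raw_body
    digest = hmac.new(secret.encode(), message, hashlib.sha256).hexdigest()
    # Constant-time comparison against the x-zm-signature header value.
    return hmac.compare_digest(f"v0={digest}".encode(), signature.encode())
```

Hash the raw request bytes rather than re-serialized JSON, since a change in key order or whitespace changes the digest. Rejecting stale timestamps as well limits replay of captured requests.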

## Hard Requirements

- Public HTTPS webhook endpoint
- Handle `endpoint.url_validation`
- Verify request signatures (and/or follow Zoom verification guidance)
- Respond `200` quickly; do heavy processing asynchronously
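
A framework-agnostic sketch of the last three requirements, assuming the validation event carries `payload.plainToken`, that Zoom expects `plainToken` and `encryptedToken` (a hex HMAC-SHA256 of `plainToken` keyed with the webhook secret) in the reply, and that validation requests are signed like other events. `handle_webhook`, the `verify` callable, and the `jobs` queue are hypothetical; `verify` stands in for your signature check.

```python
import hashlib
import hmac
import json
import queue


def handle_webhook(headers, raw_body, secret, verify, jobs):
    """Hypothetical handler: returns (HTTP status, JSON-serializable body)."""
    # Reject unauthenticated requests before parsing or signing anything.
    # `verify` is a hypothetical callable: (headers, raw_body) -> bool.
    if not verify(headers, raw_body):
        return 401, {"error": "invalid signature"}

    try:
        event = json.loads(raw_body)
    except ValueError:
        return 400, {"error": "invalid JSON"}

    if event.get("event") == "endpoint.url_validation":
        # Assumed challenge format: echo plainToken plus its HMAC-SHA256 hex digest.
        plain = event["payload"]["plainToken"]
        encrypted = hmac.new(secret.encode(), plain.encode(), hashlib.sha256).hexdigest()
        return 200, {"plainToken": plain, "encryptedToken": encrypted}

    # Hand the event to a worker and acknowledge immediately.
    jobs.put(event)
    return 200, {}


# In-memory stand-in; events are lost on restart, so use a durable queue in production.
jobs = queue.Queue()
```

Verifying before answering the challenge matters: otherwise an anonymous caller could submit any string as `plainToken` and receive its HMAC under your secret.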

## Links

- `../../rest-api/concepts/authentication-flows.md`
- `../../rest-api/examples/webhook-server.md`
- `../../webhooks/references/verification.md`
- `../references/automatic-skill-chaining-rest-webhooks.md`
- `../references/meeting-webhooks-oauth-refresh-orchestration.md`
- `../references/distributed-meeting-fallback-architecture.md`
