# Use Case: AI-Powered Team Chat Bot with LLM Integration

Build a Zoom Team Chat bot that uses an LLM (Claude or GPT) for natural language understanding and can be chained with other Zoom skills.

## Scenario

Create a chatbot that:
1. Responds to natural language queries
2. Creates Zoom meetings on request
3. Searches and retrieves chat history
4. Provides assistance across Zoom products

## Skills Required

- **zoom-team-chat** - Primary skill for chatbot functionality
- **zoom-rest-api** - For meeting creation and user management
- **oauth** - For user authentication flows (optional)
- **zoom-meeting-sdk** - For advanced meeting integrations (optional)

## Architecture

```
User sends message → Team Chat Bot receives webhook
                            ↓
                     Call LLM (Claude/GPT)
                            ↓
                     Parse LLM response for intent
                            ↓
         ┌──────────────────┼──────────────────┐
         │                  │                  │
    Create Meeting    Get User Info    Send Response
    (REST API)        (REST API)       (Team Chat)
```
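The three-way branch at the bottom of the diagram can be sketched as a lookup from intent type to handler. This is a minimal sketch: `createRouter` and the `details.name` field are hypothetical, and the handlers return strings in place of real REST API or Team Chat calls.

```javascript
// Hypothetical helper: maps each intent type to the branch that handles it.
function createRouter(handlers, fallback) {
  const table = new Map(Object.entries(handlers));
  return function route(intent) {
    // Unknown intent types fall through to the plain-reply branch.
    const handler = table.get(intent.type) ?? fallback;
    return handler(intent);
  };
}

// Stub handlers standing in for the three branches in the diagram.
const route = createRouter(
  {
    create_meeting: (intent) => `create meeting: ${intent.details.topic}`,
    find_user: (intent) => `look up user: ${intent.details.name}` // name is an assumed field
  },
  (intent) => `reply: ${intent.message}`
);

console.log(route({ type: 'create_meeting', details: { topic: 'Standup' } }));
// prints "create meeting: Standup"
```

A table keeps each new intent to one entry rather than another `if` branch.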

## Implementation Steps

### 1. Set Up the Team Chat Bot

**Skill**: `zoom-team-chat`

```javascript
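// Handle a webhook event sent to the bot (the wrapper function name is hypothetical)
async function handleWebhookEvent(event, payload) {
  switch (event) {
    case 'bot_notification': {
      const { toJid, cmd, accountId } = payload;

      // Send the user's command text to the LLM
      const llmResponse = await callClaude(cmd);

      // Check whether the LLM returned an actionable intent
      const intent = parseIntent(llmResponse);

      if (intent.type === 'create_meeting') {
        await handleCreateMeeting(toJid, accountId, intent);
      } else {
        await sendTextMessage(toJid, accountId, llmResponse);
      }
      break;
    }
  }
}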
```
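The snippets on this page call `sendTextMessage` and `sendChatbotMessage` without defining them. One possible shape is sketched here, assuming Node.js 18+ (global `fetch`). The two URLs, the client-credentials token flow, `getChatbotToken`, and the `robot_jid`/`to_jid`/`account_id` field names follow the `zoom-team-chat` skill; `basicAuthHeader` and `buildMessageBody` are hypothetical helpers.

```javascript
// Endpoints from the zoom-team-chat skill.
const TOKEN_URL = 'https://zoom.us/oauth/token';
const MESSAGE_URL = 'https://api.zoom.us/v2/im/chat/messages';

// Hypothetical helper: HTTP Basic credentials from the app's client ID and secret.
function basicAuthHeader(clientId, clientSecret) {
  return 'Basic ' + Buffer.from(`${clientId}:${clientSecret}`).toString('base64');
}

// Hypothetical helper: request body for a chatbot message.
function buildMessageBody(botJid, toJid, accountId, content) {
  return { robot_jid: botJid, to_jid: toJid, account_id: accountId, content };
}

// Requests a fresh chatbot access token.
async function getChatbotToken() {
  const { ZOOM_CLIENT_ID, ZOOM_CLIENT_SECRET } = process.env;
  const response = await fetch(TOKEN_URL, {
    method: 'POST',
    headers: {
      Authorization: basicAuthHeader(ZOOM_CLIENT_ID, ZOOM_CLIENT_SECRET),
      'Content-Type': 'application/x-www-form-urlencoded'
    },
    body: 'grant_type=client_credentials'
  });
  if (!response.ok) throw new Error(`Token request failed: ${response.status}`);
  return (await response.json()).access_token;
}

// Sends a message card ({ head, body }) as the bot.
async function sendChatbotMessage(toJid, accountId, content) {
  const token = await getChatbotToken();
  const response = await fetch(MESSAGE_URL, {
    method: 'POST',
    headers: { Authorization: `Bearer ${token}`, 'Content-Type': 'application/json' },
    body: JSON.stringify(buildMessageBody(process.env.ZOOM_BOT_JID, toJid, accountId, content))
  });
  if (!response.ok) throw new Error(`Message send failed: ${response.status}`);
  return response.json();
}

// Wraps plain text in a single message element.
function sendTextMessage(toJid, accountId, text) {
  return sendChatbotMessage(toJid, accountId, { body: [{ type: 'message', text }] });
}
```

This version requests a token for every message; caching it until it expires would avoid the extra round trip.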

### 2. Create Meeting Intent

**Skills**: `zoom-team-chat` + `zoom-rest-api`

```javascript
async function handleCreateMeeting(toJid, accountId, intent) {
  // Extract meeting details from LLM response
  const { topic, start_time, duration } = intent.details;
  
  // Create meeting using REST API
  const meeting = await fetch('https://api.zoom.us/v2/users/me/meetings', {
    method: 'POST',
    headers: {
      'Authorization': `Bearer ${userAccessToken}`,
      'Content-Type': 'application/json'
    },
    body: JSON.stringify({
      topic,
      type: 2, // Scheduled meeting
      start_time,
      duration
    })
  });
  
  const meetingData = await meeting.json();
  
  // Send meeting details back to Team Chat
  await sendChatbotMessage(toJid, accountId, {
    head: { text: 'Meeting Created' },
    body: [
      { type: 'message', text: `Meeting "${topic}" created successfully!` },
      {
        type: 'fields',
        items: [
          { key: 'Start Time', value: start_time },
          { key: 'Duration', value: `${duration} minutes` },
          { key: 'Join URL', value: meetingData.join_url }
        ]
      },
      {
        type: 'actions',
        items: [
          { text: 'Join Meeting', value: `join_${meetingData.id}`, style: 'Primary' },
          { text: 'Share Link', value: `share_${meetingData.id}`, style: 'Default' }
        ]
      }
    ]
  });
}
```
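Because `topic`, `start_time`, and `duration` come from model output, it may be worth checking them before calling the REST API. A minimal sketch follows; `validateMeetingDetails` and its specific rules are hypothetical choices for illustration, not Zoom requirements.

```javascript
// Hypothetical check on LLM-produced meeting details. Returns a list of problems.
function validateMeetingDetails(details, now = new Date()) {
  const errors = [];
  const { topic, start_time, duration } = details ?? {};

  if (typeof topic !== 'string' || topic.trim() === '') {
    errors.push('topic is required');
  }

  // Require an ISO 8601 date-time prefix, then confirm it parses to a real date.
  const looksIso = typeof start_time === 'string' && /^\d{4}-\d{2}-\d{2}T\d{2}:\d{2}/.test(start_time);
  const start = looksIso ? new Date(start_time) : null;
  if (start === null || Number.isNaN(start.getTime())) {
    errors.push('start_time must be an ISO 8601 date-time');
  } else if (start <= now) {
    errors.push('start_time must be in the future');
  }

  if (!Number.isInteger(duration) || duration <= 0) {
    errors.push('duration must be a positive number of minutes');
  }

  return errors;
}
```

When the returned list is non-empty, the bot can ask the user for the missing details instead of creating the meeting.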

### 3. LLM Integration with Intent Parsing

**Skill**: `zoom-team-chat`

```javascript
const Anthropic = require('@anthropic-ai/sdk');
const anthropic = new Anthropic({ apiKey: process.env.ANTHROPIC_API_KEY });

async function callClaude(userMessage) {
  const response = await anthropic.messages.create({
    model: 'claude-sonnet-4-20250514',
    max_tokens: 1024,
    system: `You are a Zoom assistant bot. You can help users with:
- Creating meetings
- Finding user information
- Answering questions about Zoom
- General assistance

When a user wants to create a meeting, respond with JSON:
{
  "intent": "create_meeting",
  "details": {
    "topic": "Meeting topic",
    "start_time": "ISO 8601 format",
    "duration": 60
  }
}

Otherwise, provide a helpful text response.`,
    messages: [{ role: 'user', content: userMessage }]
  });
  
  return response.content[0].text;
}

function parseIntent(llmResponse) {
  try {
    // Check if response is JSON
    if (llmResponse.trim().startsWith('{')) {
      const intent = JSON.parse(llmResponse);
      return intent;
    }
  } catch (e) {
    // Not JSON, regular text response
  }
  
  return { type: 'text_response', message: llmResponse };
}
```
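`parseIntent` only recognizes a reply that starts with `{`, so JSON wrapped in a sentence or a code fence is treated as plain text. A more tolerant variant might look like this sketch; `extractIntent` is a hypothetical name, and it assumes the reply contains at most one JSON object.

```javascript
// Hypothetical variant of parseIntent that tolerates text around the JSON object.
function extractIntent(llmResponse) {
  // Take the span from the first "{" to the last "}".
  const start = llmResponse.indexOf('{');
  const end = llmResponse.lastIndexOf('}');

  if (start !== -1 && end > start) {
    try {
      const parsed = JSON.parse(llmResponse.slice(start, end + 1));
      // Accept only objects that carry the "intent" key from the system prompt.
      if (typeof parsed.intent === 'string') {
        return { type: parsed.intent, details: parsed.details ?? {} };
      }
    } catch (e) {
      // Braces in ordinary prose: fall through to a text response.
    }
  }

  return { type: 'text_response', message: llmResponse };
}

console.log(extractIntent('Sure! {"intent": "create_meeting", "details": {"duration": 30}}').type);
// prints "create_meeting"
```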

## Skill Chaining Examples

### Example 1: Create Meeting from Chat

**User**: `/bot schedule a team standup tomorrow at 10am for 30 minutes`

**Flow**:
1. **zoom-team-chat**: Receives command via webhook
2. LLM parses: "create_meeting" intent
3. **zoom-rest-api**: Creates meeting
4. **zoom-team-chat**: Sends confirmation with buttons
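To turn "tomorrow at 10am" into an ISO 8601 `start_time`, the model needs the current date and the user's time zone, neither of which appears in the system prompt from step 3. One way to supply them is sketched here; `withTimeContext`, the prompt wording, and the source of `timeZone` are assumptions.

```javascript
// Hypothetical helper: appends date and time zone context to a system prompt.
function withTimeContext(systemPrompt, timeZone, now = new Date()) {
  return [
    systemPrompt,
    '',
    `Current time (UTC): ${now.toISOString()}`,
    `User time zone: ${timeZone}`, // assumed to come from the user's profile or bot settings
    'Resolve relative dates such as "tomorrow" in the user time zone and return start_time in UTC.'
  ].join('\n');
}

// Example with a fixed clock so the result is repeatable.
const prompt = withTimeContext(
  'You are a Zoom assistant bot.',
  'America/New_York',
  new Date('2025-01-15T14:00:00Z')
);
console.log(prompt);
```

The result would be passed as the `system` value, rebuilt on each request so the timestamp stays current.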

### Example 2: Find User and Start DM

**User**: `/bot who is John Doe?`

**Flow**:
1. **zoom-team-chat**: Receives query
2. LLM identifies: "find_user" intent
3. **zoom-rest-api**: Searches users
4. **zoom-team-chat**: Shows user info with "Send DM" button
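Steps 3 and 4 can be sketched as a name match followed by a message card. This assumes a user list has already been fetched through the REST API and filters it locally; the `id`, `first_name`, `last_name`, and `email` fields, the `dm_` button prefix, and both function names are hypothetical. The system prompt in step 3 of the implementation would also need a JSON format for `find_user`.

```javascript
// Hypothetical helper: case-insensitive match on the user's full name.
function findUsersByName(users, query) {
  const needle = query.trim().toLowerCase();
  if (needle === '') return [];
  // first_name and last_name are assumed field names.
  return users.filter((user) =>
    `${user.first_name} ${user.last_name}`.toLowerCase().includes(needle)
  );
}

// Hypothetical helper: card in the same head/body shape used for meetings.
function buildUserCard(user) {
  return {
    head: { text: `${user.first_name} ${user.last_name}` },
    body: [
      { type: 'fields', items: [{ key: 'Email', value: user.email }] },
      {
        type: 'actions',
        // The dm_ prefix is an assumption that mirrors join_ and share_.
        items: [{ text: 'Send DM', value: `dm_${user.id}`, style: 'Primary' }]
      }
    ]
  };
}
```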

### Example 3: Search Chat History

**User**: `/bot find messages about project alpha`

**Flow**:
1. **zoom-team-chat**: Receives search query
2. **zoom-rest-api**: Searches chat messages
3. **zoom-team-chat**: Displays results with links
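A rough sketch of the search and display steps, using a simple local keyword filter over messages already retrieved through the REST API in place of any server-side search. The result limit and both function names are hypothetical.

```javascript
// Hypothetical helper: keeps messages that contain every search term.
function searchMessages(messages, query, limit = 5) {
  const terms = query.toLowerCase().split(/\s+/).filter(Boolean);
  if (terms.length === 0) return [];
  return messages
    .filter((item) => {
      const text = item.message.toLowerCase();
      return terms.every((term) => text.includes(term));
    })
    .slice(0, limit);
}

// Hypothetical helper: one message element per result, or a "no results" notice.
function buildResultsCard(query, results) {
  const body = results.length === 0
    ? [{ type: 'message', text: 'No matching messages found.' }]
    : results.map((item) => ({
        type: 'message',
        text: `${item.sender}: ${item.message}`
      }));
  return { head: { text: `Results for "${query}"` }, body };
}
```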

## Environment Variables

```bash
# Team Chat (from zoom-team-chat skill)
ZOOM_CLIENT_ID=
ZOOM_CLIENT_SECRET=
ZOOM_BOT_JID=
ZOOM_VERIFICATION_TOKEN=
ZOOM_ACCOUNT_ID=

# LLM Integration
ANTHROPIC_API_KEY=    # or OPENAI_API_KEY

# Server
PORT=4000
```
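A startup check can report missing values before the first webhook arrives. This sketch assumes all five Team Chat variables are required, either LLM key is enough, and `PORT` is optional; `findMissingEnv` and `checkEnv` are hypothetical names.

```javascript
// Assumption: every Team Chat variable is required.
const REQUIRED_VARS = [
  'ZOOM_CLIENT_ID',
  'ZOOM_CLIENT_SECRET',
  'ZOOM_BOT_JID',
  'ZOOM_VERIFICATION_TOKEN',
  'ZOOM_ACCOUNT_ID'
];
// At least one of these must be set.
const LLM_KEYS = ['ANTHROPIC_API_KEY', 'OPENAI_API_KEY'];

// Hypothetical helper: lists variables that are unset or empty.
function findMissingEnv(env) {
  const missing = REQUIRED_VARS.filter((name) => !env[name]);
  if (!LLM_KEYS.some((name) => env[name])) {
    missing.push(LLM_KEYS.join(' or '));
  }
  return missing;
}

// Hypothetical helper: throws if anything is missing.
function checkEnv(env = process.env) {
  const missing = findMissingEnv(env);
  if (missing.length > 0) {
    throw new Error(`Missing environment variables: ${missing.join(', ')}`);
  }
}
```

Calling `checkEnv()` once before the server starts listening makes a misconfigured deployment fail immediately.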

## Advanced: Multi-Skill Integration

### With Webhooks

Subscribe to meeting events and post a notification in Team Chat when they fire:

```javascript
// Webhook handler for meeting events
app.post('/meeting-webhook', (req, res) => {
  const { event, payload } = req.body;
  
  if (event === 'meeting.started') {
    // Notify in Team Chat
    await sendChatbotMessage(channelJid, accountId, {
      body: [
        { type: 'message', text: `Meeting "${payload.object.topic}" has started!` },
        {
          type: 'actions',
          items: [
            { text: 'Join Now', value: `join_${payload.object.id}`, style: 'Primary' }
          ]
        }
      ]
    });
  }
  
  res.status(200).send();
});
```
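The handler above acts on any request it receives, so verifying the sender first is advisable. This sketch assumes an HMAC-SHA256 scheme in which `v0:{timestamp}:{raw body}` is signed with the app's webhook secret token and sent in `x-zm-signature` and `x-zm-request-timestamp` headers; confirm these details against the Zoom webhook documentation. Both function names are hypothetical.

```javascript
const { createHmac, timingSafeEqual } = require('crypto');

// Hypothetical helper: builds the expected signature (assumed v0 message format).
function computeSignature(secretToken, timestamp, rawBody) {
  const message = `v0:${timestamp}:${rawBody}`;
  const hash = createHmac('sha256', secretToken).update(message).digest('hex');
  return `v0=${hash}`;
}

// Hypothetical helper: compares the received signature with the expected one.
function isValidWebhook(headers, rawBody, secretToken) {
  // Header names are assumptions; Node.js lowercases incoming header names.
  const received = headers['x-zm-signature'];
  const timestamp = headers['x-zm-request-timestamp'];
  if (typeof received !== 'string' || typeof timestamp !== 'string') return false;

  const expected = Buffer.from(computeSignature(secretToken, timestamp, rawBody));
  const actual = Buffer.from(received);
  // timingSafeEqual throws on unequal lengths, so compare lengths first.
  return expected.length === actual.length && timingSafeEqual(expected, actual);
}
```

The check uses the raw request body because re-serializing parsed JSON may not reproduce the bytes that were signed.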

## Testing Checklist

- [ ] Bot responds to natural language queries
- [ ] Bot creates meetings from chat commands
- [ ] Meeting details are sent back to Team Chat
- [ ] Buttons trigger the appropriate actions
- [ ] LLM responses are parsed into the correct intent
- [ ] Failed API calls are handled and reported
- [ ] Multi-turn conversations are supported
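The last item needs more than `callClaude` provides, since it sends only the current message. A minimal in-memory sketch, assuming history is keyed by `toJid` and capped at a fixed number of turns; `ConversationStore` and its methods are hypothetical.

```javascript
// Hypothetical in-memory history, one entry per conversation key (for example, toJid).
class ConversationStore {
  constructor(maxTurns = 10) {
    this.maxTurns = maxTurns; // assumed cap on remembered user/assistant pairs
    this.histories = new Map();
  }

  // Returns prior turns plus the new user message, in messages-array form.
  buildMessages(key, userMessage) {
    const history = this.histories.get(key) ?? [];
    return [...history, { role: 'user', content: userMessage }];
  }

  // Stores one completed exchange and drops the oldest pairs beyond the cap.
  recordTurn(key, userMessage, reply) {
    const history = [
      ...this.buildMessages(key, userMessage),
      { role: 'assistant', content: reply }
    ];
    this.histories.set(key, history.slice(-2 * this.maxTurns));
  }
}
```

Trimming whole pairs keeps the history starting on a user message. The history is lost on restart, so a production deployment would likely need external storage.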

## Resources

- [zoom-team-chat skill](../../team-chat/SKILL.md)
- [zoom-rest-api skill](../../rest-api/SKILL.md)
- [oauth skill](../../oauth/SKILL.md)
- [Chatbot Setup Example](../../team-chat/examples/chatbot-setup.md)
- [LLM Integration Example](../../team-chat/examples/llm-integration.md)
- [Claude Chatbot Sample](https://github.com/zoom/zoom-chatbot-claude-sample)

## Next Steps

1. Build a basic chatbot using [Chatbot Setup](../../team-chat/examples/chatbot-setup.md)
2. Add LLM integration
3. Implement intent parsing
4. Add REST API calls for meetings
5. Test the end-to-end flow
6. Deploy to production
