# Testing & Development Environment

Set up development and testing environments for Zoom integrations.

## Overview

Zoom provides several options for development and testing:
- Development app credentials (separate from production)
- Test accounts
- Local webhook testing tools
- SDK sandbox modes

## Skills Needed

- **general** - App configuration
- **webhooks** - Webhook testing

---

## Development vs Production Apps

### Create Separate Apps

**Always create separate apps for development and production:**

| Environment | Purpose | Credentials |
|-------------|---------|-------------|
| Development | Testing, debugging | Dev Client ID/Secret |
| Production | Live users | Prod Client ID/Secret |

1. Go to [Zoom Marketplace](https://marketplace.zoom.us/)
2. Create "MyApp - Development" for testing
3. Create "MyApp - Production" for live deployment
4. Use environment variables to switch between them

```bash
# .env.development
ZOOM_CLIENT_ID=dev_client_id_here
ZOOM_CLIENT_SECRET=dev_secret_here
ZOOM_ACCOUNT_ID=dev_account_id

# .env.production
ZOOM_CLIENT_ID=prod_client_id_here
ZOOM_CLIENT_SECRET=prod_secret_here
ZOOM_ACCOUNT_ID=prod_account_id
```
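Because both files use the same variable names, application code does not need to know which environment it is running in. A minimal sketch, assuming the chosen file has already been loaded into `process.env`; `loadZoomConfig` is a hypothetical helper name:

```javascript
const REQUIRED_KEYS = ['ZOOM_CLIENT_ID', 'ZOOM_CLIENT_SECRET', 'ZOOM_ACCOUNT_ID'];

// Hypothetical helper: read Zoom credentials and fail fast if any are missing
function loadZoomConfig(env = process.env) {
  const missing = REQUIRED_KEYS.filter((key) => !env[key]);
  if (missing.length > 0) {
    throw new Error(`Missing environment variables: ${missing.join(', ')}`);
  }

  return {
    clientId: env.ZOOM_CLIENT_ID,
    clientSecret: env.ZOOM_CLIENT_SECRET,
    accountId: env.ZOOM_ACCOUNT_ID,
  };
}
```

On Node.js 20.6 or later, one way to pick the file is `node --env-file=.env.development server.js`. Keep both `.env` files out of version control.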

---

## Test Accounts

### Option 1: Developer Account

Use your own Zoom account for initial development:
- Free tier works for basic API testing
- Pro account needed for SDK testing
- Create test meetings manually

### Option 2: Zoom Developer Sandbox (ISV Partners)

ISV partners can request sandbox accounts:
- Contact Zoom partnership team
- Isolated test environment
- Multiple test users

### Option 3: Programmatic Test Users

Create test users via API (requires admin account):

```javascript
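const axios = require('axios');

// Create a test user; accessToken must have permission to create users
async function createTestUser(accessToken) {
  const response = await axios.post(
    'https://api.zoom.us/v2/users',
    {
      action: 'create',  // Sends the user an activation email
      user_info: {
        email: 'testuser+1@yourcompany.com',  // Use + alias
        type: 1,  // Basic user
        first_name: 'Test',
        last_name: 'User'
      }
    },
    { headers: { 'Authorization': `Bearer ${accessToken}` } }
  );
  return response.data;
}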
```
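The call above needs an `accessToken`. A minimal sketch of obtaining one, assuming a Server-to-Server OAuth app (suggested by `ZOOM_ACCOUNT_ID` in the environment files) and Node.js 18+ for the global `fetch`; `buildTokenRequest` and `getAccessToken` are hypothetical helper names:

```javascript
// Hypothetical helper: build the account_credentials token request
// Assumption: the app is a Server-to-Server OAuth app
function buildTokenRequest({ clientId, clientSecret, accountId }) {
  const params = new URLSearchParams({
    grant_type: 'account_credentials',
    account_id: accountId,
  });
  const basic = Buffer.from(`${clientId}:${clientSecret}`).toString('base64');

  return {
    url: `https://zoom.us/oauth/token?${params}`,
    headers: { Authorization: `Basic ${basic}` },
  };
}

// Hypothetical helper: exchange the app credentials for an access token
async function getAccessToken(credentials) {
  const { url, headers } = buildTokenRequest(credentials);
  const response = await fetch(url, { method: 'POST', headers });
  if (!response.ok) {
    throw new Error(`Token request failed: ${response.status}`);
  }
  const data = await response.json();
  return data.access_token;
}
```

Keeping request construction separate from the network call lets you unit test it without contacting Zoom.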

**Tip**: If your mail provider supports plus addressing, use email aliases (`testuser+1@yourcompany.com`, `testuser+2@yourcompany.com`) so that all test-user mail routes to one inbox.
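To create several users at once, you can generate the request bodies from one base address. A small sketch reusing the payload shape above; `buildTestUsers` and the numbered last names are illustrative assumptions:

```javascript
// Hypothetical helper: build one create-user payload per + alias
function buildTestUsers(baseEmail, count) {
  const [localPart, domain] = baseEmail.split('@');

  return Array.from({ length: count }, (_, index) => ({
    action: 'create',
    user_info: {
      email: `${localPart}+${index + 1}@${domain}`,
      type: 1,  // Basic user
      first_name: 'Test',
      last_name: `User ${index + 1}`,  // Assumed naming scheme
    },
  }));
}
```

Post the payloads one at a time rather than in parallel to reduce the chance of hitting rate limits.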

---

## Local Webhook Testing

### Option 1: ngrok (Recommended)

Expose your local development webhook server to the internet for testing:

```bash
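# Install ngrok
npm install -g ngrok

# One-time setup: add the authtoken from your ngrok dashboard
ngrok config add-authtoken YOUR_AUTHTOKEN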

# Start your local server
node server.js  # Running on port 3000

# In another terminal, create tunnel
ngrok http 3000
```

Example output (your forwarding URL will differ):
```
Forwarding  https://abc123.ngrok.io -> http://YOUR_DEV_HOST:3000
```

Append your webhook path to the forwarding URL (for example, `https://abc123.ngrok.io/webhook`) and set it as your webhook URL in Zoom Marketplace.

### Option 2: Cloudflare Tunnel

```bash
# Install cloudflared with Homebrew
brew install cloudflare/cloudflare/cloudflared

# Create tunnel
LOCAL_WEBHOOK_BASE_URL="http://YOUR_DEV_HOST:3000"
cloudflared tunnel --url "$LOCAL_WEBHOOK_BASE_URL"
```

### Option 3: localtunnel

```bash
npm install -g localtunnel
lt --port 3000
```

### Webhook URL Validation

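Zoom requires you to validate your webhook endpoint. It sends an `endpoint.url_validation` event containing a `plainToken`, and your server must respond with that token plus its HMAC-SHA256 hash, keyed with your app's webhook secret token: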

```javascript
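const crypto = require('crypto');
const express = require('express');

const app = express();
app.use(express.json());  // Required so req.body is parsed

const ZOOM_WEBHOOK_SECRET = process.env.ZOOM_WEBHOOK_SECRET;

app.post('/webhook', (req, res) => {
  // Handle Zoom's endpoint validation
  if (req.body.event === 'endpoint.url_validation') {
    const hashForValidate = crypto
      .createHmac('sha256', ZOOM_WEBHOOK_SECRET)
      .update(req.body.payload.plainToken)
      .digest('hex');

    return res.json({
      plainToken: req.body.payload.plainToken,
      encryptedToken: hashForValidate
    });
  }

  // Handle actual events
  // ...

  // Acknowledge receipt so the request does not hang
  res.sendStatus(200);
});

app.listen(3000);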
```
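URL validation only proves you control the endpoint; regular events should also have their `x-zm-signature` header checked. A minimal sketch, assuming Zoom's `v0:{timestamp}:{body}` signing format and a timestamp in seconds (confirm both against the current webhook docs). The name `isValidZoomSignature` and the five-minute tolerance are assumptions:

```javascript
const crypto = require('crypto');

const TOLERANCE_SECONDS = 300;  // Assumed window for rejecting replayed requests

// Hypothetical helper: check x-zm-signature against the raw request body
function isValidZoomSignature({ secret, signature, timestamp, rawBody, nowMs = Date.now() }) {
  if (typeof signature !== 'string') return false;

  // Reject missing, non-numeric, or stale timestamps
  const age = Math.abs(nowMs / 1000 - Number(timestamp));
  if (!Number.isFinite(age) || age > TOLERANCE_SECONDS) return false;

  const hash = crypto
    .createHmac('sha256', secret)
    .update(`v0:${timestamp}:${rawBody}`)
    .digest('hex');

  const expected = Buffer.from(`v0=${hash}`);
  const received = Buffer.from(signature);

  // timingSafeEqual throws on different lengths, so compare lengths first
  return expected.length === received.length && crypto.timingSafeEqual(expected, received);
}
```

With Express, the `verify` option of `express.json()` gives access to the raw bytes, which avoids mismatches caused by re-serializing the parsed body.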

---

## SDK Development Mode

### Meeting SDK Web

Enable debug logging:

```javascript
import ZoomMtgEmbedded from '@zoom/meetingsdk/embedded';

const client = ZoomMtgEmbedded.createClient();

client.init({
  debug: true,  // Enable debug logs
  zoomAppRoot: document.getElementById('meetingSDKElement'),
  language: 'en-US',
});
```
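To avoid shipping debug logs to live users, you can derive the flag from the environment instead of hard-coding it. A small sketch, assuming your bundler exposes an environment name such as `process.env.NODE_ENV`; `buildInitOptions` is a hypothetical helper:

```javascript
// Hypothetical helper: enable debug logs everywhere except production
function buildInitOptions(zoomAppRoot, environment) {
  return {
    debug: environment !== 'production',
    zoomAppRoot,
    language: 'en-US',
  };
}
```

Pass the result to `client.init(...)` in place of the inline object.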

### Video SDK Web

```javascript
import ZoomVideo from '@zoom/videosdk';

const client = ZoomVideo.createClient();

await client.init('en-US', 'CDN', {
  enforceMultipleVideos: true,
  stayAwake: true,
  patchJsMedia: true,
  leaveOnPageUnload: true,
});

// Enable debug mode
ZoomVideo.setLogLevel('debug');
```

### Native SDKs (iOS/Android/Desktop)

Enable verbose logging:

```swift
// iOS
import ZoomVideoSDK

let initParams = ZoomVideoSDKInitParams()
initParams.enableLog = true
initParams.logFilePrefix = "videosdk_debug"
```

```kotlin
// Android
import us.zoom.sdk.ZoomVideoSDKInitParams

val initParams = ZoomVideoSDKInitParams().apply {
    enableLog = true
    logFilePrefix = "videosdk_debug"
}
```

---

## Mock Webhook Events

### Manual Testing with curl

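Test your webhook handler locally. The `v0=test` signature is a placeholder, so a handler that verifies signatures should reject this request: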

```bash
LOCAL_WEBHOOK_BASE_URL="http://YOUR_DEV_HOST:3000"

# Simulate meeting.started event
curl -X POST "$LOCAL_WEBHOOK_BASE_URL/webhook" \
  -H "Content-Type: application/json" \
  -H "x-zm-signature: v0=test" \
  -H "x-zm-request-timestamp: $(date +%s)" \
  -d '{
    "event": "meeting.started",
    "payload": {
      "account_id": "abc123",
      "object": {
        "id": "123456789",
        "uuid": "abcd-1234-efgh",
        "topic": "Test Meeting",
        "host_id": "xyz789"
      }
    }
  }'
```
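To exercise the full path without disabling signature checks, sign the mock event with your development webhook secret. A minimal sketch, assuming Zoom's `v0:{timestamp}:{body}` HMAC-SHA256 format and Node.js 18+ for `fetch`; `signMockEvent` and `sendMockEvent` are hypothetical names:

```javascript
const crypto = require('crypto');

// Hypothetical helper: serialize once so the signed bytes match the sent bytes
function signMockEvent(secret, event, timestamp = Math.floor(Date.now() / 1000)) {
  const body = JSON.stringify(event);
  const hash = crypto
    .createHmac('sha256', secret)
    .update(`v0:${timestamp}:${body}`)  // Assumed signing format
    .digest('hex');

  return {
    body,
    headers: {
      'Content-Type': 'application/json',
      'x-zm-signature': `v0=${hash}`,
      'x-zm-request-timestamp': String(timestamp),
    },
  };
}

// Hypothetical helper: POST the signed event and return the HTTP status
async function sendMockEvent(baseUrl, secret, event) {
  const { body, headers } = signMockEvent(secret, event);
  const response = await fetch(`${baseUrl}/webhook`, { method: 'POST', headers, body });
  return response.status;
}
```

Call `sendMockEvent` with your local base URL and the same `meeting.started` payload used in the curl example.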

### Webhook Replay Tool

Build a simple replay tool for testing:

```javascript
const fs = require('fs');

// Save incoming webhooks to file
app.post('/webhook', (req, res) => {
  const filename = `webhooks/${Date.now()}_${req.body.event}.json`;
  fs.writeFileSync(filename, JSON.stringify(req.body, null, 2));
  
  // Process normally...
});

// Replay saved webhook
async function replayWebhook(filename) {
  const payload = JSON.parse(fs.readFileSync(filename));
  await processWebhook(payload);
}
```
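Since each filename starts with the time it was saved, you can replay a whole capture in arrival order. A minimal sketch, assuming the `{timestamp}_{event}.json` naming above; `replayAll` is a hypothetical helper and `handler` stands in for your own event processor:

```javascript
const fs = require('fs');
const path = require('path');

// Hypothetical helper: replay every saved webhook, oldest first
async function replayAll(directory, handler) {
  const files = fs.readdirSync(directory)
    .filter((name) => name.endsWith('.json'))
    .sort((a, b) => parseInt(a, 10) - parseInt(b, 10));  // Numeric timestamp prefix

  // Await each call so events are processed one at a time
  for (const name of files) {
    const payload = JSON.parse(fs.readFileSync(path.join(directory, name), 'utf8'));
    await handler(payload);
  }
  return files.length;
}
```

Running the same capture twice is also a quick way to check that your handler tolerates duplicate events.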

---

## Testing Checklist

### Before Going Live

- [ ] Test OAuth flow end-to-end
- [ ] Verify webhook signature validation
- [ ] Test with multiple user types (host, participant, admin)
- [ ] Handle rate limiting gracefully
- [ ] Test error scenarios (invalid tokens, network failures)
- [ ] Verify recording download permissions
- [ ] Test SDK on all target platforms
- [ ] Load test with expected user volume
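For the rate limiting item, one common approach is exponential backoff on HTTP 429 responses. A minimal sketch, assuming axios-style errors (`error.response.status`); the name `withRateLimitRetry`, the retry count, and the delays are assumptions rather than Zoom recommendations:

```javascript
const sleep = (ms) => new Promise((resolve) => setTimeout(resolve, ms));

// Hypothetical helper: retry only on 429, doubling the delay each time
async function withRateLimitRetry(fn, { maxRetries = 3, baseDelayMs = 1000, wait = sleep } = {}) {
  for (let attempt = 0; ; attempt++) {
    try {
      return await fn();
    } catch (error) {
      const rateLimited = error.response?.status === 429;
      if (!rateLimited || attempt >= maxRetries) throw error;
      await wait(baseDelayMs * 2 ** attempt);
    }
  }
}
```

Injecting `wait` lets tests record the delays instead of sleeping. Short backoff will not help with a daily quota, so the final error is rethrown for the caller to handle.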

### API Testing

```javascript
// Test helper for API calls
async function testAPICall(name, fn) {
  console.log(`Testing: ${name}`);
  try {
    const result = await fn();
    console.log(`Pass: ${name}`);
    return result;
  } catch (error) {
    console.error(`Fail: ${name}:`, error.message);
    throw error;
  }
}

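// Run tests (createMeeting, getMeeting, and deleteMeeting are your own API wrappers)
async function runTests() {
  const meeting = await testAPICall('Create meeting', () =>
    createMeeting({ topic: 'Test' })
  );
  const meetingId = meeting.id;  // Assumes createMeeting returns the response body

  await testAPICall('Get meeting', () =>
    getMeeting(meetingId)
  );
  await testAPICall('Delete meeting', () =>
    deleteMeeting(meetingId)
  );
}

runTests().catch(() => { process.exitCode = 1; });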
```
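The helper above covers calls that should succeed. For error scenarios such as invalid tokens, a companion helper can assert that a call fails with a specific status. A minimal sketch, assuming axios-style errors; `expectAPIError` is a hypothetical name:

```javascript
// Hypothetical helper: pass only if fn rejects with the expected HTTP status
async function expectAPIError(name, fn, expectedStatus) {
  try {
    await fn();
  } catch (error) {
    const status = error.response?.status;  // undefined for network failures
    if (status === expectedStatus) {
      console.log(`Pass: ${name}`);
      return;
    }
    throw new Error(`Fail: ${name}: expected ${expectedStatus}, got ${status}`);
  }
  throw new Error(`Fail: ${name}: call succeeded unexpectedly`);
}
```

For example, call an endpoint with a deliberately invalid token and expect a 401.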

---

## Debugging Tips

### Enable Request Logging

```javascript
const axios = require('axios');

// Log all requests
axios.interceptors.request.use(config => {
  console.log(`-> ${config.method.toUpperCase()} ${config.url}`);
  return config;
});

axios.interceptors.response.use(
  response => {
    console.log(`<- ${response.status} ${response.config.url}`);
    return response;
  },
  error => {
    console.error(`<- ${error.response?.status} ${error.config?.url}`);
    console.error('Error:', error.response?.data);
    throw error;
  }
);
```
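These interceptors print full URLs, which can leak credentials if a token is passed as a query parameter. A small sketch for masking them before logging; `redactUrl` is a hypothetical helper, and the parameter names `access_token` and `token` are assumptions you should adjust to your requests:

```javascript
// Hypothetical helper: mask token values in a URL's query string
// Assumption: secrets appear as access_token or token parameters
function redactUrl(url = '') {
  return url.replace(/([?&](?:access_token|token)=)[^&#]*/gi, '$1REDACTED');
}
```

Wrap `config.url` with `redactUrl(...)` in each log statement. A string replacement is used here because axios URLs can be relative, which `new URL()` rejects without a base.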

### SDK Log Collection

See [SDK Logs & Troubleshooting](../references/sdk-logs-troubleshooting.md) for collecting SDK debug logs.

## Resources

- **ngrok**: https://ngrok.com/
- **Postman Collection**: https://developers.zoom.us/docs/api/rest/postman/
- **Developer Forum**: https://devforum.zoom.us/
