# Token and Scope Troubleshooting (Highest-Frequency Pattern)

Token and scope errors are the most common failure mode across Zoom REST API integrations and SDK backends. Typical symptoms:

- `Invalid access token`
- `Access token is expired`
- `does not contain scopes:[...]`
- "works for me but not for other users/accounts"
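
A minimal sketch for sorting the first three symptoms into buckets before triage. `classify_error` and the bucket names are hypothetical, and it is an assumption that the scope message can arrive combined with `Invalid access token` in one string.

```python
def classify_error(message: str) -> str:
    """Map an error message to a triage bucket (hypothetical helper)."""
    text = message.lower()
    # Assumption: scope errors may also contain "Invalid access token",
    # so the more specific scope check runs first.
    if "does not contain scopes" in text:
        return "missing_scope"
    if "access token is expired" in text:
        return "expired_token"
    if "invalid access token" in text:
        return "invalid_token"
    return "unknown"


# `example:read` is a placeholder scope name.
print(classify_error("Invalid access token, does not contain scopes:[example:read]"))
```

Matching on message text is brittle, so treat the result as a triage hint rather than control flow.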

## Skills Needed

| Order | Skill | Purpose |
|------:|------|---------|
| 1 | **zoom-oauth** | Understand which grant type you are using and why |
| 2 | **zoom-rest-api** | Tie the failing endpoint to required scopes and app type |
| 3 | **zoom-webhooks** (optional) | Verify you are validating webhook requests correctly |

## Triage Checklist

### 1. Identify Which Token You Are Using

Ask:

- Which app type: **Server-to-Server OAuth**, **General App (User OAuth)**, **Chatbot**, **Meeting SDK**, **Video SDK**?
- Which token: user OAuth access token, S2S OAuth access token, bot token, SDK JWT?

Rule of thumb:

- REST calls generally require an **OAuth access token** (S2S or user-level, depending on the endpoint).
- SDK join flows require an **SDK JWT/signature**, and some flows also need a product-specific token (for example, a ZAK).
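
If you are unsure whether a string is an SDK JWT, decoding its payload locally can help. This is a minimal sketch with hypothetical helpers; the claim names it looks for (`tpc` for Video SDK; `appKey`, `sdkKey`, or `mn` for Meeting SDK) are assumptions to confirm against the SDK auth docs.

```python
import base64
import json
from typing import Optional


def peek_jwt_claims(token: str) -> Optional[dict]:
    """Decode a JWT payload WITHOUT verifying its signature (debugging only)."""
    parts = token.split(".")
    if len(parts) != 3:
        return None
    # JWT segments are unpadded base64url, so restore the padding first.
    payload = parts[1] + "=" * (-len(parts[1]) % 4)
    try:
        claims = json.loads(base64.urlsafe_b64decode(payload))
    except ValueError:
        return None
    return claims if isinstance(claims, dict) else None


def guess_token_kind(token: str) -> str:
    """Guess the token type from its claim names (hypothetical helper)."""
    claims = peek_jwt_claims(token) or {}
    # Assumption: these claim names identify the SDK signatures.
    if "tpc" in claims:
        return "video_sdk_jwt"
    if {"appKey", "sdkKey", "mn"} & claims.keys():
        return "meeting_sdk_jwt"
    return "not_an_sdk_jwt"
```

A result of `video_sdk_jwt` or `meeting_sdk_jwt` for a token sent on a REST call that expects OAuth suggests the wrong token is being used.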

### 2. Confirm the Exact Endpoint and Operation

Token scope errors are endpoint-specific. Capture:

- HTTP method + path (example: `GET /v2/users/me/token?type=zak`)
- full error response body from Zoom
- the token's `scope` string (if present in the token response)
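
One way to collect these three items into a single shareable record, without including the token itself. `build_report` and the scope names are hypothetical, and the sketch assumes a space-delimited `scope` string and a comma-separated list inside `scopes:[...]`.

```python
import re

SCOPES_RE = re.compile(r"does not contain scopes:\s*\[([^\]]*)\]")


def build_report(method: str, path: str, body: str, scope: str = "") -> dict:
    """Bundle the triage inputs (hypothetical helper). Never add the raw token."""
    match = SCOPES_RE.search(body)
    # Assumption: scopes in the error message are comma-separated.
    named = [s.strip() for s in match.group(1).split(",") if s.strip()] if match else []
    return {
        "request": f"{method.upper()} {path}",
        "error_body": body,
        # Assumption: the token response lists scopes separated by spaces.
        "granted_scopes": sorted(scope.split()),
        "scopes_named_in_error": named,
    }


# Placeholder error body and scope names.
report = build_report(
    "get",
    "/v2/users/me/token?type=zak",
    '{"message": "does not contain scopes:[example:read, example:read:admin]"}',
    "other:read",
)
print(report)
```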

### 3. Map Endpoint -> Required Scopes

Do not guess scopes.

- Look up the endpoint's required scopes in the `zoom-rest-api` references.
- Use `general/references/authorization-patterns.md` for RBAC and scope validation strategies.
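
A minimal sketch of an explicit endpoint-to-scope table that fails loudly instead of guessing. The path, scope names, and `is_authorized` are hypothetical placeholders, and it assumes any one of the listed scopes is sufficient; check the endpoint reference for the actual rule.

```python
# Placeholder entries: copy the real values from the endpoint reference.
ACCEPTED_SCOPES = {
    ("GET", "/v2/example/{id}"): {"example:read", "example:read:admin"},
}


def is_authorized(method: str, path_template: str, scope: str) -> bool:
    """Check granted scopes against the table (hypothetical helper)."""
    key = (method.upper(), path_template)
    if key not in ACCEPTED_SCOPES:
        # Refuse to guess when the endpoint has not been mapped.
        raise LookupError(f"No scope mapping for {key[0]} {key[1]}")
    # Assumption: holding any one of the accepted scopes is enough.
    return bool(ACCEPTED_SCOPES[key] & set(scope.split()))
```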

### 4. Scope Changes Require Re-Consent (User OAuth)

If you add scopes after users have already installed or authorized the app, those users may need to reauthorize before the new scopes are granted.
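
A minimal sketch that compares a user's stored scopes with what the app now needs and returns a consent URL only when something is missing. `reauth_url` is hypothetical, and the authorize URL and its parameters are assumptions based on the standard authorization code flow.

```python
from typing import Optional, Set
from urllib.parse import urlencode

# Assumption: confirm this endpoint in the zoom-oauth skill.
AUTHORIZE_URL = "https://zoom.us/oauth/authorize"


def reauth_url(
    required: Set[str], granted_scope: str, client_id: str, redirect_uri: str, state: str
) -> Optional[str]:
    """Return a consent URL if scopes are missing, else None (hypothetical helper)."""
    if required <= set(granted_scope.split()):
        return None
    query = urlencode(
        {
            "response_type": "code",
            "client_id": client_id,
            "redirect_uri": redirect_uri,
            # Use a random per-request value and verify it on the callback.
            "state": state,
        }
    )
    return f"{AUTHORIZE_URL}?{query}"
```

Storing the granted `scope` string alongside each user's tokens makes this check possible before an API call fails.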

### 5. "Works on My Account" Usually Means One of These

- the failing account has a different plan or different features enabled
- the failing user lacks an admin role or privilege
- the endpoint requires an `:admin` scope, but the token only has the user-level scope
- the request uses `me` in a way that does not match the app type
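
The last two causes can be checked in code. Both helpers and the `app_type` labels are hypothetical. The sketch assumes admin scopes differ from user scopes only by the `:admin` suffix. User OAuth apps must use `me`, and S2S callers must pass an explicit user ID or email.

```python
from typing import Optional
from urllib.parse import quote

ADMIN_SUFFIX = ":admin"


def has_user_scope_only(required: str, granted_scope: str) -> bool:
    """True if an admin scope is required but only its user variant was granted."""
    granted = set(granted_scope.split())
    if not required.endswith(ADMIN_SUFFIX) or required in granted:
        return False
    # Assumption: the user variant is the same name without the suffix.
    return required[: -len(ADMIN_SUFFIX)] in granted


def user_path(app_type: str, user_id: Optional[str] = None) -> str:
    """Build a users path for the given app type (hypothetical helper)."""
    if app_type == "user_oauth":
        # User OAuth apps must use `me`, not a user ID.
        return "/v2/users/me"
    if user_id:
        return f"/v2/users/{quote(user_id, safe='@')}"
    # S2S OAuth apps must use an actual user ID or email.
    raise ValueError("Pass an explicit user ID or email for this app type")
```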

## Common Fix Patterns

- Add the missing scopes, then have users reauthorize (User OAuth).
- Use the correct grant: S2S for backend automation across an account, User OAuth when acting on behalf of users.
- Confirm that the endpoint supports your app type; some endpoints do not accept every token type.
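
To show where the two grants differ, this minimal sketch builds (but does not send) each token request. The helpers are hypothetical; the token URL, HTTP Basic client authentication, and the `account_credentials` / `account_id` parameters are assumptions to confirm in the `zoom-oauth` skill.

```python
import base64
from urllib.parse import urlencode
from urllib.request import Request

# Assumption: confirm this endpoint and the grant parameters before use.
TOKEN_URL = "https://zoom.us/oauth/token"


def token_request(client_id: str, client_secret: str, params: dict) -> Request:
    """Build a form-encoded token request using HTTP Basic client auth."""
    creds = base64.b64encode(f"{client_id}:{client_secret}".encode()).decode()
    return Request(
        TOKEN_URL,
        data=urlencode(params).encode(),
        headers={
            "Authorization": f"Basic {creds}",
            "Content-Type": "application/x-www-form-urlencoded",
        },
        method="POST",
    )


def s2s_params(account_id: str) -> dict:
    """Account-level automation: no user consent step."""
    return {"grant_type": "account_credentials", "account_id": account_id}


def user_oauth_params(code: str, redirect_uri: str) -> dict:
    """Acting for a user: exchange the code returned after consent."""
    return {"grant_type": "authorization_code", "code": code, "redirect_uri": redirect_uri}
```

Logging the `grant_type` next to each failing request is a cheap way to spot a token minted by the wrong flow.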

## Links

- `../references/authorization-patterns.md`
- `../../rest-api/troubleshooting/token-scope-playbook.md`
- `../../oauth/SKILL.md`

