# Transcription Bot (Linux)

Build a production-ready transcription bot using Meeting SDK for Linux to automatically transcribe Zoom meetings.

## Overview

A transcription bot joins Zoom meetings as a visible participant, captures raw audio, and streams it to a transcription service (AssemblyAI, Whisper, etc.) for real-time or post-meeting transcription.

## Skills Needed

- **[meeting-sdk/linux](../../meeting-sdk/linux/SKILL.md)** - Primary (headless meeting bot)
- **[zoom-rest-api](../../rest-api/SKILL.md)** - Get meeting details and OBF (On Behalf Of) tokens
- **[zoom-oauth](../../oauth/SKILL.md)** - JWT token generation for SDK auth

## Architecture

```
┌──────────────┐    ┌─────────────────┐    ┌──────────────────┐    ┌──────────────┐
│  Meeting     │───▶│ Meeting SDK Bot │───▶│  Raw Audio       │───▶│ Transcription│
│  Started     │    │ (Linux/Docker)  │    │  Stream (PCM)    │    │  Service     │
│              │    │                 │    │  32kHz, 16-bit   │    │ (AssemblyAI) │
└──────────────┘    └─────────────────┘    └──────────────────┘    └──────────────┘
                            │                        │                       │
                            ▼                        ▼                       ▼
                    ┌─────────────────┐    ┌──────────────────┐    ┌──────────────┐
                    │ 1. Get OBF Token│    │ 2. StartRaw      │    │ 3. Store     │
                    │    (REST API)   │    │    Recording     │    │    Transcript│
                    └─────────────────┘    └──────────────────┘    └──────────────┘
```
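The 32kHz, 16-bit format in the diagram determines how much data the bot has to buffer and upload. A minimal sketch of that arithmetic, assuming interleaved PCM; `pcm_bytes` is a hypothetical helper, and the mono channel count and 100 ms window are example values:

```cpp
#include <cstddef>
#include <cstdint>

// Hypothetical helper: bytes needed for `ms` milliseconds of interleaved PCM.
constexpr std::size_t pcm_bytes(std::uint32_t sample_rate_hz,
                                std::uint32_t channels,
                                std::uint32_t bits_per_sample,
                                std::uint64_t ms) {
    return static_cast<std::size_t>(static_cast<std::uint64_t>(sample_rate_hz) *
                                    channels * (bits_per_sample / 8) * ms / 1000);
}

// Example values (assumed mono): checked at compile time.
static_assert(pcm_bytes(32000, 1, 16, 100) == 6400, "100 ms window");
static_assert(pcm_bytes(32000, 1, 16, 1000) == 64000, "one second");
static_assert(pcm_bytes(32000, 1, 16, 3600000) == 230400000, "one hour");
```

A one-hour mono meeting is therefore about 230 MB of raw PCM, and base64 encoding adds roughly a third on top of that when streaming.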

## Implementation Steps

### Step 1: Generate JWT & OBF Tokens

**JWT Token** (SDK authentication):
```bash
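# Using zoom-oauth skill (your-auth-service.com is a placeholder for your own token service)
curl -X POST https://your-auth-service.com/generate-jwt \
  -H "Content-Type: application/json" \
  -d '{"client_id": "YOUR_CLIENT_ID", "client_secret": "YOUR_CLIENT_SECRET"}'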
```
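To show what such a token service does internally, here is a minimal sketch of assembling an HS256 JWT from the client ID and secret. The claim names (`sdkKey`, `mn`, `role`, `iat`, `exp`, `tokenExp`) follow the bot-authentication reference, `base64url` and `make_sdk_jwt` are hypothetical helpers, and the HMAC-SHA256 primitive is passed in so it can come from a vetted crypto library:

```cpp
#include <cstdint>
#include <functional>
#include <string>

// Hypothetical helper: base64url without padding, as JWTs require.
std::string base64url(const std::string& in) {
    static const char table[] =
        "ABCDEFGHIJKLMNOPQRSTUVWXYZabcdefghijklmnopqrstuvwxyz0123456789-_";
    std::string out;
    std::uint32_t acc = 0;
    int bits = 0;  // Unconsumed low-order bits held in acc
    for (unsigned char c : in) {
        acc = (acc << 8) | c;
        bits += 8;
        while (bits >= 6) {
            bits -= 6;
            out.push_back(table[(acc >> bits) & 0x3F]);
        }
    }
    if (bits > 0) out.push_back(table[(acc << (6 - bits)) & 0x3F]);
    return out;
}

// Takes (key, message) and returns the raw HMAC-SHA256 bytes.
using HmacSha256 =
    std::function<std::string(const std::string&, const std::string&)>;

// Hypothetical helper: builds header.payload.signature.
// Assumes client_id and meeting_number need no JSON escaping.
std::string make_sdk_jwt(const std::string& client_id,
                         const std::string& client_secret,
                         const std::string& meeting_number,
                         int role,  // 0 = participant, 1 = host
                         std::int64_t now_s, std::int64_t ttl_s,
                         const HmacSha256& hmac) {
    const std::string header = R"({"alg":"HS256","typ":"JWT"})";
    const std::string expiry = std::to_string(now_s + ttl_s);
    const std::string payload = "{\"sdkKey\":\"" + client_id + "\",\"mn\":\"" +
                                meeting_number + "\",\"role\":" +
                                std::to_string(role) + ",\"iat\":" +
                                std::to_string(now_s) + ",\"exp\":" + expiry +
                                ",\"tokenExp\":" + expiry + "}";
    const std::string signing_input = base64url(header) + "." + base64url(payload);
    return signing_input + "." + base64url(hmac(client_secret, signing_input));
}
```

The signature covers the encoded `header.payload` string, not the raw JSON, so the two parts must be encoded before signing.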

**OBF Token** (join external meetings):
```bash
# Via REST API
curl -X POST "https://api.zoom.us/v2/users/{userId}/token?type=obf&ttl=7200" \
  -H "Authorization: Bearer YOUR_ACCESS_TOKEN"
```

See: [zoom-oauth](../../oauth/SKILL.md), [bot-authentication](../../meeting-sdk/references/bot-authentication.md)

### Step 2: Initialize Meeting SDK

**Full implementation**: [meeting-sdk/linux](../../meeting-sdk/linux/linux.md)

```cpp
#include "zoom_sdk.h"
#include <glib.h>

USING_ZOOM_SDK_NAMESPACE

// Initialize SDK
InitParam init_params;
init_params.strWebDomain = "https://zoom.us";
init_params.enableLogByDefault = true;
init_params.rawdataOpts.audioRawDataMemoryMode = ZoomSDKRawDataMemoryModeHeap;

SDKError err = InitSDK(init_params);
if (err != SDKERR_SUCCESS) {
    std::cerr << "InitSDK failed: " << err << std::endl;
    return 1;
}

// Authenticate SDK with JWT
AuthContext auth_ctx;
auth_ctx.jwt_token = jwt_token_from_step1;

IAuthService* auth_service;
CreateAuthService(&auth_service);
auth_service->SetEvent(new MyAuthDelegate());
auth_service->SDKAuth(auth_ctx);
```

### Step 3: Join Meeting

```cpp
// In onAuthenticationReturn callback
class MyAuthDelegate : public IAuthServiceEvent {
    void onAuthenticationReturn(AuthResult ret) override {
        if (ret == AUTHRET_SUCCESS) {
            JoinParam join_param;
            join_param.userType = SDK_UT_WITHOUT_LOGIN;
            
            auto& params = join_param.param.withoutloginuserJoin;
            params.meetingNumber = 1234567890;
            params.userName = "Transcription Bot";
            params.psw = meeting_password;
            params.isVideoOff = true;   // Bot doesn't need video
            params.isAudioOff = false;  // Need audio for transcription
            params.app_privilege_token = obf_token;  // From Step 1
            
            meeting_service->Join(join_param);
        }
    }
};
```
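The meeting number above is hard-coded. If the bot is handed a join link instead, both join fields can be extracted from it. A minimal sketch, assuming links shaped like `https://zoom.us/j/<number>?pwd=<value>` and that the SDK accepts the `pwd` value as `psw`; `JoinInfo` and `parse_join_url` are hypothetical names:

```cpp
#include <cstdint>
#include <regex>
#include <stdexcept>
#include <string>

// Hypothetical holder for the values JoinParam needs.
struct JoinInfo {
    std::uint64_t meeting_number;
    std::string password;  // Empty when the link has no pwd parameter
};

// Hypothetical helper. Assumes the /j/<number>?pwd=<value> link shape and
// does not percent-decode the password.
JoinInfo parse_join_url(const std::string& url) {
    static const std::regex number_re(R"(/j/(\d+))");
    static const std::regex pwd_re(R"([?&]pwd=([^&#]+))");

    std::smatch match;
    if (!std::regex_search(url, match, number_re)) {
        throw std::invalid_argument("no meeting number in join URL");
    }
    JoinInfo info{std::stoull(match[1].str()), ""};
    if (std::regex_search(url, match, pwd_re)) {
        info.password = match[1].str();
    }
    return info;
}
```

Keep the returned `JoinInfo` alive until `Join()` returns, since `password.c_str()` points into it.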

### Step 4: Start Raw Recording & Subscribe to Audio

```cpp
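#include "meeting_service_components/meeting_recording_interface.h"
#include "rawdata/rawdata_audio_helper_interface.h"
#include "rawdata/zoom_rawdata_api.h"
#include <iostream>

// The remaining IMeetingServiceEvent callbacks are omitted but must also be implemented.
class MyMeetingDelegate : public IMeetingServiceEvent {
public: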
    void onMeetingStatusChanged(MeetingStatus status, int iResult) override {
        if (status == MEETING_STATUS_INMEETING) {
            std::cout << "[BOT] Joined meeting successfully" << std::endl;
            
            // Get recording controller
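            auto* record_ctrl = meeting_service->GetMeetingRecordingController();
            if (!record_ctrl) {
                std::cerr << "[ERROR] Failed to get recording controller" << std::endl;
                return;
            }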
            
            // Check permission
            SDKError can_record = record_ctrl->CanStartRawRecording();
            if (can_record != SDKERR_SUCCESS) {
                std::cerr << "[ERROR] Cannot start raw recording: " << can_record << std::endl;
                std::cerr << "Need: host/co-host OR recording token" << std::endl;
                return;
            }
            
            // Start raw recording (enables raw data access)
            SDKError err = record_ctrl->StartRawRecording();
            if (err != SDKERR_SUCCESS) {
                std::cerr << "[ERROR] StartRawRecording failed: " << err << std::endl;
                return;
            }
            
            std::cout << "[BOT] Raw recording started, subscribing to audio..." << std::endl;
            
            // Subscribe to audio
            auto* audio_helper = GetAudioRawdataHelper();
            if (!audio_helper) {
                std::cerr << "[ERROR] Failed to get audio helper" << std::endl;
                return;
            }
            
            SDKError audio_err = audio_helper->subscribe(new TranscriptionAudioDelegate());
            if (audio_err != SDKERR_SUCCESS) {
                std::cerr << "[ERROR] Audio subscribe failed: " << audio_err << std::endl;
            } else {
                std::cout << "[BOT] Subscribed to audio successfully" << std::endl;
            }
        }
    }
};
```

### Step 5: Process Audio & Send to Transcription Service

```cpp
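#include <cstdint>
#include <fstream>

// AssemblyAIClient is defined in Step 6. Any remaining IZoomSDKAudioRawDataDelegate
// callbacks are omitted but must also be implemented.
class TranscriptionAudioDelegate : public IZoomSDKAudioRawDataDelegate {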
private:
    AssemblyAIClient transcription_client;
    std::ofstream debug_file;  // For debugging: save raw audio
    
public:
    TranscriptionAudioDelegate() {
        // Initialize transcription service connection
        transcription_client.connect();
        
        // Optional: Save raw audio for debugging
        debug_file.open("meeting_audio.pcm", std::ios::binary);
    }
    
    void onMixedAudioRawDataReceived(AudioRawData* data) override {
        // Get audio properties
        uint32_t sample_rate = data->GetSampleRate();  // Typically 32000 Hz
        uint32_t channels = data->GetChannelNum();     // 1 (mono) or 2 (stereo)
        uint32_t buffer_len = data->GetBufferLen();
        char* buffer = data->GetBuffer();
        
        // Send to transcription service
        transcription_client.send_audio(buffer, buffer_len, sample_rate, channels);
        
        // Optional: Save for debugging
        if (debug_file.is_open()) {
            debug_file.write(buffer, buffer_len);
        }
    }
    
    void onOneWayAudioRawDataReceived(AudioRawData* data, uint32_t node_id) override {
        // Per-user audio (optional - for speaker diarization)
        // node_id identifies the speaker
    }
    
    ~TranscriptionAudioDelegate() {
        transcription_client.disconnect();
        if (debug_file.is_open()) {
            debug_file.close();
        }
    }
};
```
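The delegate above sends audio over the network from inside the SDK callback, so a slow connection stalls the callback. One way to decouple them is to copy each buffer into a bounded queue and let a worker thread upload it. A minimal sketch; `AudioQueue` is a hypothetical class and the drop-oldest policy is a design choice, not SDK behavior:

```cpp
#include <condition_variable>
#include <cstddef>
#include <deque>
#include <mutex>
#include <utility>
#include <vector>

// Hypothetical bounded hand-off between the SDK callback and an upload thread.
class AudioQueue {
public:
    explicit AudioQueue(std::size_t max_chunks)
        : max_chunks_(max_chunks > 0 ? max_chunks : 1) {}

    // Callback side: copies the buffer and never waits on the network.
    void push(const char* buffer, std::size_t len) {
        {
            std::lock_guard<std::mutex> lock(mutex_);
            if (closed_) return;
            if (chunks_.size() >= max_chunks_) {
                chunks_.pop_front();  // Assumed policy: drop the oldest chunk
                ++dropped_;
            }
            chunks_.emplace_back(buffer, buffer + len);
        }
        ready_.notify_one();
    }

    // Worker side: blocks for a chunk; returns false once closed and drained.
    bool pop(std::vector<char>& out) {
        std::unique_lock<std::mutex> lock(mutex_);
        ready_.wait(lock, [this] { return closed_ || !chunks_.empty(); });
        if (chunks_.empty()) return false;
        out = std::move(chunks_.front());
        chunks_.pop_front();
        return true;
    }

    // Rejects further pushes and wakes any waiting worker.
    void close() {
        {
            std::lock_guard<std::mutex> lock(mutex_);
            closed_ = true;
        }
        ready_.notify_all();
    }

    std::size_t dropped() const {
        std::lock_guard<std::mutex> lock(mutex_);
        return dropped_;
    }

private:
    const std::size_t max_chunks_;
    mutable std::mutex mutex_;
    std::condition_variable ready_;
    std::deque<std::vector<char>> chunks_;
    std::size_t dropped_ = 0;
    bool closed_ = false;
};
```

With this in place, `onMixedAudioRawDataReceived` calls `push(buffer, buffer_len)` and the worker loops on `pop()` and `send_audio()`. Dropping the oldest audio keeps live captions current; a post-meeting transcript would instead favor a larger queue or a spill to disk.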

### Step 6: Handle Transcription Results

```cpp
class AssemblyAIClient {
private:
    WebSocketClient ws;
    std::string api_key;
    
public:
    void connect() {
        ws.connect("wss://api.assemblyai.com/v2/realtime/ws?sample_rate=32000", {
            {"Authorization": api_key}
        });
        
        // Listen for transcription results
        ws.on_message([](const std::string& message) {
            json result = json::parse(message);
            if (result["message_type"] == "FinalTranscript") {
                std::string text = result["text"];
                float confidence = result["confidence"];
                
                std::cout << "[TRANSCRIPT] " << text << " (confidence: " << confidence << ")" << std::endl;
                
                // Store in database
                save_to_database(text, timestamp);
            }
        });
    }
    
    void send_audio(char* buffer, size_t len, uint32_t sample_rate, uint32_t channels) {
        // Convert PCM to base64 (AssemblyAI expects base64-encoded audio)
        std::string encoded = base64_encode((unsigned char*)buffer, len);
        
        json audio_data = {
            {"audio_data", encoded}
        };
        
        ws.send(audio_data.dump());
    }
};
```
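`send_audio()` relies on a `base64_encode` helper and does not act on `channels`. A minimal sketch of both missing pieces, for 16-bit PCM and a transcription service that expects mono; `downmix_to_mono` is a hypothetical helper that averages the channels:

```cpp
#include <cstddef>
#include <cstdint>
#include <cstring>
#include <string>
#include <vector>

// Standard base64 with '=' padding.
std::string base64_encode(const unsigned char* data, std::size_t len) {
    static const char table[] =
        "ABCDEFGHIJKLMNOPQRSTUVWXYZabcdefghijklmnopqrstuvwxyz0123456789+/";
    std::string out;
    std::uint32_t acc = 0;
    int bits = 0;  // Unconsumed low-order bits held in acc
    for (std::size_t i = 0; i < len; ++i) {
        acc = (acc << 8) | data[i];
        bits += 8;
        while (bits >= 6) {
            bits -= 6;
            out.push_back(table[(acc >> bits) & 0x3F]);
        }
    }
    if (bits > 0) out.push_back(table[(acc << (6 - bits)) & 0x3F]);
    while (out.size() % 4 != 0) out.push_back('=');
    return out;
}

// Hypothetical helper: averages each frame's channels into one sample.
// Reads the buffer as frames of one 16-bit sample per channel; a trailing partial frame is ignored.
std::vector<std::int16_t> downmix_to_mono(const char* buffer, std::size_t len,
                                          std::uint32_t channels) {
    std::vector<std::int16_t> mono;
    if (channels == 0) return mono;
    const std::size_t frame_bytes = sizeof(std::int16_t) * channels;
    mono.reserve(len / frame_bytes);
    for (std::size_t off = 0; off + frame_bytes <= len; off += frame_bytes) {
        std::int32_t sum = 0;  // Wider type so the sum cannot overflow 16 bits
        for (std::uint32_t ch = 0; ch < channels; ++ch) {
            std::int16_t sample;
            std::memcpy(&sample, buffer + off + ch * sizeof(sample), sizeof(sample));
            sum += sample;
        }
        mono.push_back(static_cast<std::int16_t>(sum / static_cast<std::int32_t>(channels)));
    }
    return mono;
}
```

Reading samples with `memcpy` avoids alignment and aliasing problems that a direct cast of the `char*` buffer can cause.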

## Production Patterns

### Retry Logic for Meeting Join

**See**: [meeting-sdk-bot.md](../../meeting-sdk/linux/meeting-sdk-bot.md)

```cpp
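#include <chrono>
#include <iostream>
#include <thread>

// meeting_service and join_param come from the earlier steps; waitForJoinCallback() is a placeholder.
// The waits here block the calling thread, so the GLib main loop must keep running
// elsewhere or the join status callback never arrives.
bool joinMeetingWithRetry(int max_attempts = 5, int retry_interval_ms = 60000) {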
    for (int attempt = 1; attempt <= max_attempts; attempt++) {
        std::cout << "[JOIN] Attempt " << attempt << "/" << max_attempts << std::endl;
        
        SDKError err = meeting_service->Join(join_param);
        
        if (err == SDKERR_SUCCESS && waitForJoinCallback()) {
            std::cout << "[JOIN] Success!" << std::endl;
            return true;
        }
        
        if (attempt < max_attempts) {
            std::cout << "[JOIN] Retrying in " << (retry_interval_ms / 1000) << "s..." << std::endl;
            std::this_thread::sleep_for(std::chrono::milliseconds(retry_interval_ms));
        }
    }
    
    std::cerr << "[JOIN] Failed after " << max_attempts << " attempts" << std::endl;
    return false;
}
```
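The retry loop depends on `waitForJoinCallback()`, which has to turn the asynchronous status callback into a yes/no answer. A minimal sketch using a condition variable with a timeout, assuming the waiting thread is not the one that delivers SDK callbacks; `JoinLatch` is a hypothetical class:

```cpp
#include <chrono>
#include <condition_variable>
#include <mutex>

// Hypothetical bridge between onMeetingStatusChanged and the retry loop.
class JoinLatch {
public:
    // Call before each Join() so a previous attempt's result is discarded.
    void reset() {
        std::lock_guard<std::mutex> lock(mutex_);
        state_ = State::Pending;
    }

    // Call from the status callback with the outcome of the attempt.
    void signal(bool joined) {
        {
            std::lock_guard<std::mutex> lock(mutex_);
            state_ = joined ? State::Joined : State::Failed;
        }
        changed_.notify_all();
    }

    // True only if the join succeeded; failure and timeout both return false.
    bool wait_for(std::chrono::milliseconds timeout) {
        std::unique_lock<std::mutex> lock(mutex_);
        changed_.wait_for(lock, timeout, [this] { return state_ != State::Pending; });
        return state_ == State::Joined;
    }

private:
    enum class State { Pending, Joined, Failed };
    std::mutex mutex_;
    std::condition_variable changed_;
    State state_ = State::Pending;
};
```

`onMeetingStatusChanged()` would call `signal(true)` on `MEETING_STATUS_INMEETING` and `signal(false)` on a failure status, and `waitForJoinCallback()` becomes a call to `wait_for()` with a timeout of your choosing.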

### Docker Deployment

**Dockerfile**:
```dockerfile
FROM ubuntu:22.04

# Install dependencies
RUN apt-get update && apt-get install -y \
    build-essential cmake \
    libx11-xcb1 libxcb-xfixes0 libxcb-shape0 libxcb-shm0 \
    libxcb-randr0 libxcb-image0 libxcb-keysyms1 libxcb-xtest0 \
    libglib2.0-dev libcurl4-openssl-dev \
    pulseaudio pulseaudio-utils

# Setup PulseAudio for headless audio
RUN mkdir -p ~/.config && \
    echo "[General]\nsystem.audio.type=default" > ~/.config/zoomus.conf

# Copy SDK and app
COPY zoom_meeting_sdk/ /app/lib/
COPY transcription_bot /app/

# Setup PulseAudio virtual devices
COPY setup-pulseaudio.sh /app/
RUN chmod +x /app/setup-pulseaudio.sh

CMD ["/app/setup-pulseaudio.sh && /app/transcription_bot"]
```

**setup-pulseaudio.sh**:
```bash
#!/bin/bash
# Start PulseAudio daemon
pulseaudio --start --exit-idle-time=-1

# Create virtual speaker
pactl load-module module-null-sink sink_name=virtual_speaker

# Create virtual microphone
pactl load-module module-null-sink sink_name=virtual_mic

echo "PulseAudio configured for headless operation"
```

## Configuration Management

**Environment Variables** (.env):
```bash
# Zoom SDK Credentials
ZOOM_CLIENT_ID=your_client_id
ZOOM_CLIENT_SECRET=your_client_secret

# Meeting Info
ZOOM_MEETING_NUMBER=1234567890
ZOOM_MEETING_PASSWORD=abc123

# Transcription Service
ASSEMBLYAI_API_KEY=your_api_key

# Bot Config
BOT_NAME="Transcription Bot"
BOT_JOIN_RETRY_ATTEMPTS=5
BOT_JOIN_RETRY_INTERVAL_MS=60000
```

**Loading config**:
```cpp
#include <cstdlib>

struct BotConfig {
    std::string client_id;
    std::string client_secret;
    uint64_t meeting_number;
    std::string meeting_password;
    std::string bot_name;
    int join_retry_attempts;
    int join_retry_interval_ms;
};

BotConfig loadConfig() {
    BotConfig cfg;
    cfg.client_id = getenv("ZOOM_CLIENT_ID") ?: "";
    cfg.client_secret = getenv("ZOOM_CLIENT_SECRET") ?: "";
    cfg.meeting_number = std::stoull(getenv("ZOOM_MEETING_NUMBER") ?: "0");
    cfg.meeting_password = getenv("ZOOM_MEETING_PASSWORD") ?: "";
    cfg.bot_name = getenv("BOT_NAME") ?: "Transcription Bot";
    cfg.join_retry_attempts = atoi(getenv("BOT_JOIN_RETRY_ATTEMPTS") ?: "5");
    cfg.join_retry_interval_ms = atoi(getenv("BOT_JOIN_RETRY_INTERVAL_MS") ?: "60000");
    return cfg;
}
```

## Common Issues & Solutions

### Issue: Raw Recording Permission Denied

**Error**: `CanStartRawRecording()` returns `SDKERR_NO_PERMISSION`

**Solution**:
1. Make the bot **host/co-host**, OR
2. Join with a **recording token** from the [REST API](https://developers.zoom.us/docs/meeting-sdk/apis/#operation/meetingLocalRecordingJoinToken), OR
3. Have the host grant the bot recording permission manually

**See**: [meeting-sdk-bot.md#raw-recording-permission-denied](../../meeting-sdk/linux/meeting-sdk-bot.md#raw-recording-permission-denied)
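When the host grants permission manually, it can arrive after the bot has joined, while Step 4 checks only once at join time. A minimal sketch of a gate that starts capture as soon as both conditions hold, assuming both updates arrive on the same thread; `CaptureGate` is a hypothetical class, and the `start` callable stands in for `StartRawRecording()` plus the audio subscription:

```cpp
#include <functional>
#include <utility>

// Hypothetical gate: runs `start` once the bot is in the meeting AND allowed to record.
// Not thread-safe: assumes both setters are called from the same callback thread.
class CaptureGate {
public:
    explicit CaptureGate(std::function<bool()> start) : start_(std::move(start)) {}

    void set_in_meeting(bool value) {
        in_meeting_ = value;
        update();
    }

    void set_permission(bool value) {
        allowed_ = value;
        update();
    }

    bool started() const { return started_; }

private:
    void update() {
        if (!in_meeting_ || !allowed_) {
            started_ = false;     // Re-arm after leaving or losing permission
        } else if (!started_) {
            started_ = start_();  // A false result is retried on the next update
        }
    }

    std::function<bool()> start_;
    bool in_meeting_ = false;
    bool allowed_ = false;
    bool started_ = false;
};
```

Feed `set_in_meeting()` from `onMeetingStatusChanged()` and `set_permission()` from the result of `CanStartRawRecording()` each time you re-check it. The order of the two events no longer matters, and repeated notifications do not subscribe twice.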

### Issue: No Audio in Docker

**Error**: Audio subscription succeeds but no audio callbacks

**Solution**: Create `~/.config/zoomus.conf`:
```bash
mkdir -p ~/.config
echo "[General]\nsystem.audio.type=default" > ~/.config/zoomus.conf
```

**See**: [linux-reference.md#pulseaudio-setup](../../meeting-sdk/linux/references/linux-reference.md#pulseaudio-setup)

### Issue: Callbacks Not Firing

**Error**: `onMeetingStatusChanged()` never called after `Join()`

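**Solution**: SDK callbacks only fire while a GLib main loop is running, so start one once the SDK is initialized and authentication is underway: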
```cpp
#include <glib.h>

GMainLoop* loop = g_main_loop_new(NULL, FALSE);
g_main_loop_run(loop);    // Blocks until g_main_loop_quit(loop) is called
g_main_loop_unref(loop);  // Release the loop on shutdown
```

## Related Use Cases

- **[AI Meeting Assistant](ai-integration.md)** - Add AI analysis on top of transcription
- **[Recording Bot](../../meeting-sdk/linux/concepts/high-level-scenarios.md#scenario-2-recording-bot)** - Record video + audio with sync
- **[Real-time Media Streams](real-time-media-streams.md)** - Alternative: RTMS for invisible bots

## Related Skills

- **[meeting-sdk/linux](../../meeting-sdk/linux/SKILL.md)** - Complete Meeting SDK Linux guide
- **[zoom-rest-api](../../rest-api/SKILL.md)** - Get meetings, OBF tokens
- **[zoom-oauth](../../oauth/SKILL.md)** - JWT token generation

## Sample Code

**Complete sample**: [meeting-sdk/linux/concepts/high-level-scenarios.md](../../meeting-sdk/linux/concepts/high-level-scenarios.md#scenario-1)

**Official samples**:
- https://github.com/zoom/meetingsdk-linux-raw-recording-sample
- https://github.com/zoom/meetingsdk-headless-linux-sample

## Key Takeaways

✅ **Use OBF tokens** to join external meetings (the token's owner must be present)  
✅ **Set up PulseAudio** for Docker/headless audio access  
✅ **Call StartRawRecording()** before subscribing to audio  
✅ **Use heap memory mode** for raw data (`ZoomSDKRawDataMemoryModeHeap`)  
✅ **Implement retry logic** for meeting join (an OBF join fails until the owner is present)  
✅ **Run a GLib main loop** so callbacks fire  
✅ **Stream audio in real time** for the lowest transcription latency
