# Usage Reporting & Analytics

Get meeting statistics, usage reports, and billing data from Zoom.

## Overview

Access Zoom's reporting APIs to track meeting usage and participant statistics, and to generate analytics for billing, compliance, or business intelligence.

## Skills Needed

- **zoom-rest-api** - Primary

## Report Types

| Report | Description |
|--------|-------------|
| Daily usage | Meetings per day, minutes used |
| Meeting details | Participant list, join/leave times |
| Webinar reports | Attendee, Q&A, poll data |
| Billing reports | Usage for billing purposes |

## Prerequisites

- Admin or owner account
- `report:read` scope

## Quick Start

```bash
# Get the daily usage report (year=2024, month=1); replace {accessToken} first
curl --request GET \
  --header "Authorization: Bearer {accessToken}" \
  --url "https://api.zoom.us/v2/report/daily?year=2024&month=1"

# Get the participants of one meeting; replace {meetingId} and {accessToken} first
curl --request GET \
  --header "Authorization: Bearer {accessToken}" \
  --url "https://api.zoom.us/v2/report/meetings/{meetingId}/participants"
```

## Common Tasks

### Daily/Monthly Usage Summaries

```javascript
const axios = require('axios');

// Get daily usage report
async function getDailyUsage(year, month) {
  const response = await axios.get(
    `https://api.zoom.us/v2/report/daily`,
    {
      params: { year, month },
      headers: { 'Authorization': `Bearer ${accessToken}` }
    }
  );
  
  // Returns: dates[], total_meeting_minutes, total_meetings, total_participants
  return response.data;
}

// Aggregate monthly statistics
async function getMonthlyStats(year, month) {
  const daily = await getDailyUsage(year, month);
  
  return {
    totalMeetings: daily.dates.reduce((sum, d) => sum + d.meetings, 0),
    totalMinutes: daily.dates.reduce((sum, d) => sum + d.meeting_minutes, 0),
    totalParticipants: daily.dates.reduce((sum, d) => sum + d.participants, 0),
    averageMeetingDuration: daily.dates.length > 0 
      ? daily.total_meeting_minutes / daily.total_meetings 
      : 0,
    peakDay: daily.dates.reduce((max, d) => 
      d.meetings > max.meetings ? d : max, { meetings: 0 }
    )
  };
}

/**
 * Get user-level activity: every meeting reported for a user in a date range.
 * Follows `next_page_token` until the API stops returning one.
 *
 * @param userId - Inserted into the request path.
 * @param fromDate - Sent as the `from` query parameter.
 * @param toDate - Sent as the `to` query parameter.
 * @returns The `meetings` entries from all pages, in response order.
 */
async function getUserActivity(userId, fromDate, toDate) {
  const meetings = [];
  let nextPageToken = null;

  do {
    const response = await axios.get(
      `https://api.zoom.us/v2/report/users/${userId}/meetings`,
      {
        params: {
          from: fromDate,
          to: toDate,
          page_size: 300,
          next_page_token: nextPageToken
        },
        headers: { 'Authorization': `Bearer ${accessToken}` }
      }
    );

    meetings.push(...response.data.meetings);
    nextPageToken = response.data.next_page_token;
  } while (nextPageToken);

  return meetings;
}
```

### Per-Meeting Participant Reports

```javascript
/**
 * Get all participant records for a meeting.
 * Follows `next_page_token` until the API stops returning one.
 *
 * @param meetingId - Meeting ID (number or string) or meeting UUID.
 * @returns The `participants` entries from all pages, in response order.
 */
async function getMeetingParticipants(meetingId) {
  // Numeric IDs have no .includes(), so normalize to a string first
  const id = String(meetingId);

  // If UUID contains / or //, double-encode it
  const encodedId = id.includes('/')
    ? encodeURIComponent(encodeURIComponent(id))
    : id;

  const participants = [];
  let nextPageToken = null;

  do {
    const response = await axios.get(
      `https://api.zoom.us/v2/report/meetings/${encodedId}/participants`,
      {
        params: { page_size: 300, next_page_token: nextPageToken },
        headers: { 'Authorization': `Bearer ${accessToken}` }
      }
    );

    participants.push(...response.data.participants);
    nextPageToken = response.data.next_page_token;
  } while (nextPageToken);

  return participants;
}

/**
 * Calculate meeting metrics from participant records.
 * People are identified by `user_email`, falling back to `name`.
 *
 * @param participants - Records with join_time, leave_time and user_email or name.
 * @param graceMinutes - Tolerance before someone counts as late or early (default 5).
 * @returns Unique participant count, peak concurrency, average minutes per
 *   record (0 for no records), and counts of late joiners and early leavers
 *   relative to the earliest join and the latest leave in the data.
 */
function calculateMeetingMetrics(participants, graceMinutes = 5) {
  const msPerMinute = 60 * 1000;
  const attendance = new Map();
  let totalMinutes = 0;

  for (const p of participants) {
    const key = p.user_email || p.name;
    const join = new Date(p.join_time).getTime();
    const leave = new Date(p.leave_time).getTime();
    totalMinutes += (leave - join) / msPerMinute;

    // Merge repeat records so a rejoin is not counted as a late join or early leave
    const seen = attendance.get(key);
    attendance.set(key, {
      firstJoin: seen ? Math.min(seen.firstJoin, join) : join,
      lastLeave: seen ? Math.max(seen.lastLeave, leave) : leave
    });
  }

  const spans = [...attendance.values()];
  const meetingStart = spans.reduce((min, s) => Math.min(min, s.firstJoin), Infinity);
  const meetingEnd = spans.reduce((max, s) => Math.max(max, s.lastLeave), -Infinity);
  const graceMs = graceMinutes * msPerMinute;

  return {
    totalParticipants: attendance.size,
    peakConcurrent: calculatePeakConcurrent(participants),
    averageAttendanceDuration: participants.length > 0
      ? totalMinutes / participants.length
      : 0,
    lateJoiners: spans.filter(s => s.firstJoin - meetingStart > graceMs).length,
    earlyLeavers: spans.filter(s => meetingEnd - s.lastLeave > graceMs).length
  };
}

/**
 * Find the largest number of participant records that overlap in time.
 *
 * @param participants - Records with join_time and leave_time.
 * @returns The peak count, or 0 for an empty list.
 */
function calculatePeakConcurrent(participants) {
  const events = participants.flatMap(p => [
    { time: new Date(p.join_time).getTime(), delta: 1 },
    { time: new Date(p.leave_time).getTime(), delta: -1 }
  ]);

  // On equal timestamps apply leaves (-1) before joins (+1), so back-to-back
  // sessions are not counted as overlapping regardless of input order
  events.sort((a, b) => a.time - b.time || a.delta - b.delta);

  let current = 0;
  let peak = 0;
  for (const { delta } of events) {
    current += delta;
    peak = Math.max(peak, current);
  }

  return peak;
}
```

### Webinar Analytics

```javascript
/**
 * Collect webinar participants (panelists + attendees), absentees, Q&A and polls.
 * The four requests are started together; if any rejects, this call rejects.
 *
 * @param webinarId - Passed to each of the four fetchers.
 * @returns An object with participants, absentees, qa and polls.
 */
async function getWebinarReport(webinarId) {
  const fetchers = [
    getWebinarParticipants,
    getWebinarAbsentees,
    getWebinarQA,
    getWebinarPolls
  ];
  const results = await Promise.all(fetchers.map(fetchPart => fetchPart(webinarId)));

  return {
    participants: results[0],
    absentees: results[1],
    qa: results[2],
    polls: results[3]
  };
}

/**
 * Get all participant records for a webinar.
 * Follows `next_page_token` until the API stops returning one.
 *
 * @param webinarId - Inserted into the request path.
 * @returns The `participants` entries from all pages, in response order.
 */
async function getWebinarParticipants(webinarId) {
  const participants = [];
  let nextPageToken = null;

  do {
    const response = await axios.get(
      `https://api.zoom.us/v2/report/webinars/${webinarId}/participants`,
      {
        params: { page_size: 300, next_page_token: nextPageToken },
        headers: { 'Authorization': `Bearer ${accessToken}` }
      }
    );

    participants.push(...response.data.participants);
    nextPageToken = response.data.next_page_token;
  } while (nextPageToken);

  return participants;
}

async function getWebinarAbsentees(webinarId) {
  const response = await axios.get(
    `https://api.zoom.us/v2/report/webinars/${webinarId}/absentees`,
    { headers: { 'Authorization': `Bearer ${accessToken}` }}
  );
  return response.data.registrants;
}

/**
 * Get the Q&A report for a webinar.
 *
 * @param webinarId - Inserted into the request path.
 * @returns The `questions` field of the response body.
 */
async function getWebinarQA(webinarId) {
  const endpoint = `https://api.zoom.us/v2/report/webinars/${webinarId}/qa`;
  const headers = { 'Authorization': `Bearer ${accessToken}` };

  const { data } = await axios.get(endpoint, { headers });
  return data.questions;
}

/**
 * Get the poll report for a webinar.
 *
 * @param webinarId - Inserted into the request path.
 * @returns The `questions` field of the response body.
 */
async function getWebinarPolls(webinarId) {
  const endpoint = `https://api.zoom.us/v2/report/webinars/${webinarId}/polls`;
  const headers = { 'Authorization': `Bearer ${accessToken}` };

  const { data } = await axios.get(endpoint, { headers });
  return data.questions;
}

// Calculate webinar engagement score
function calculateEngagementScore(report) {
  const { participants, absentees, qa, polls } = report;
  
  const registeredCount = participants.length + absentees.length;
  const attendedCount = participants.length;
  const participatedInQA = new Set(qa.map(q => q.email)).size;
  const participatedInPolls = new Set(polls.flatMap(p => p.email)).size;
  
  return {
    attendanceRate: (attendedCount / registeredCount * 100).toFixed(1),
    qaParticipation: (participatedInQA / attendedCount * 100).toFixed(1),
    pollParticipation: (participatedInPolls / attendedCount * 100).toFixed(1),
    totalQuestions: qa.length,
    averageAttendanceDuration: average(participants.map(p => p.duration))
  };
}
```

### Exporting Data for BI Tools

```javascript
const { Parser } = require('json2csv');
const fs = require('fs');

/**
 * Export the meetings reported for the `me` user to a CSV file for BI tools.
 *
 * @param fromDate - Sent as the `from` query parameter.
 * @param toDate - Sent as the `to` query parameter.
 * @param outputPath - File path the CSV is written to.
 * @returns outputPath, after the file has been written.
 */
async function exportMeetingsToCSV(fromDate, toDate, outputPath) {
  // Get all meetings in date range, following next_page_token
  const meetings = [];
  let nextPageToken = null;

  do {
    const response = await axios.get(
      'https://api.zoom.us/v2/report/users/me/meetings',
      {
        params: {
          from: fromDate,
          to: toDate,
          page_size: 300,
          next_page_token: nextPageToken
        },
        headers: { 'Authorization': `Bearer ${accessToken}` }
      }
    );

    meetings.push(...response.data.meetings);
    nextPageToken = response.data.next_page_token;
  } while (nextPageToken);

  // Flatten for CSV
  const flatMeetings = meetings.map(m => ({
    id: m.id,
    uuid: m.uuid,
    topic: m.topic,
    start_time: m.start_time,
    end_time: m.end_time,
    duration_minutes: m.duration,
    participants_count: m.participants_count,
    host_email: m.host_email,
    has_recording: m.has_recording ? 'yes' : 'no'
  }));

  // List the columns explicitly: with no meetings there is no row to infer them from
  const fields = [
    'id',
    'uuid',
    'topic',
    'start_time',
    'end_time',
    'duration_minutes',
    'participants_count',
    'host_email',
    'has_recording'
  ];
  const parser = new Parser({ fields });
  const csv = parser.parse(flatMeetings);

  fs.writeFileSync(outputPath, csv);
  return outputPath;
}

/**
 * Export meetings as JSON records to the data warehouse.
 * `getAllMeetings` and `bigquery` are not defined in this snippet; supply your own.
 *
 * @param fromDate - Passed through to getAllMeetings.
 * @param toDate - Passed through to getAllMeetings.
 */
async function exportToDataWarehouse(fromDate, toDate) {
  const meetings = await getAllMeetings(fromDate, toDate);

  // Nothing to load: skip the insert rather than send an empty row set
  if (meetings.length === 0) {
    return;
  }

  // One timestamp per batch so rows from the same run can be grouped
  const ingestedAt = new Date().toISOString();

  // Transform for BigQuery/Snowflake
  const records = meetings.map(m => ({
    ...m,
    _ingested_at: ingestedAt,
    _source: 'zoom_api'
  }));

  // Send to warehouse
  await bigquery.dataset('zoom').table('meetings').insert(records);
}

// Scheduled export job
const cron = require('node-cron');

// Run at 1 AM daily and export a single day of meetings
cron.schedule('0 1 * * *', async () => {
  // toISOString() is UTC, so this is the UTC date 24 hours ago (YYYY-MM-DD)
  const yesterday = new Date(Date.now() - 24 * 60 * 60 * 1000);
  const from = yesterday.toISOString().split('T')[0];
  const to = from;

  try {
    await exportToDataWarehouse(from, to);
    console.log(`Exported data for ${from}`);
  } catch (err) {
    // Log the failed date so the export can be re-run for it
    console.error(`Export failed for ${from}`, err);
  }
});
```

## Data Retention Notes

- **Meeting/Webinar reports**: Available for 12 months
- **Participant reports**: Available for 1 month after the meeting ends
- **QSS (Quality of Service Subscription)**: Available for 30 days

## Resources

- **Reports API**: https://developers.zoom.us/docs/api/rest/reference/zoom-api/methods/#tag/Reports
- **Dashboard API**: https://developers.zoom.us/docs/api/rest/reference/zoom-api/methods/#tag/Dashboards
