# User and Meeting Creation Chain

Create a user account and immediately schedule a meeting for that user.

## Overview

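A common provisioning pattern: create a new Zoom user via the REST API, wait for activation, then create a meeting for that user. Order matters: a user created with the `create` action stays `pending` until activation, and creating a meeting for a user who is not yet active can fail with a 404.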

## Skills Needed

| Order | Skill | Purpose |
|-------|-------|---------|
| 1 | **zoom-rest-api** | Create user account |
| 2 | **zoom-rest-api** | Create meeting for user |
| (Optional) | **webhooks** | Receive user activation event |

## Skill Chaining Flow

```
┌─────────────────────────────────────────────────────────────────────────┐
│                       USER + MEETING CREATION FLOW                      │
└─────────────────────────────────────────────────────────────────────────┘

┌─────────────────────────────────────────────────────────────────────────┐
│ 1. Create User (zoom-rest-api)                                          │
│    └── POST /users                                                      │
│    └── action: "create" | "autoCreate" | "custCreate" | "ssoCreate"     │
│    └── Returns: user_id, status                                         │
└─────────────────────────────────────────────────────────────────────────┘
                                    │
                                    ▼
┌─────────────────────────────────────────────────────────────────────────┐
│ 2. Wait for User Activation                                             │
│    └── Option A: Poll GET /users/{userId} until status = "active"       │
│    └── Option B: Listen for user.activated webhook                      │
│    └── Option C: Use autoCreate (auto-activates)                        │
└─────────────────────────────────────────────────────────────────────────┘
                                    │
                                    ▼
┌─────────────────────────────────────────────────────────────────────────┐
│ 3. Create Meeting (zoom-rest-api)                                       │
│    └── POST /users/{userId}/meetings                                    │
│    └── Returns: meeting_id, join_url, start_url                         │
└─────────────────────────────────────────────────────────────────────────┘
```

## Prerequisites

- Zoom app using Server-to-Server OAuth (recommended) or user-authorized OAuth
- Scopes: `user:write:admin`, `meeting:write:admin`
- Admin privileges on the Zoom account
- **See [Authorization Patterns](../references/authorization-patterns.md)** for RBAC and permission validation middleware
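
A missing scope otherwise surfaces only when a later call fails, possibly after the user already exists. Here is a minimal sketch of an up-front check, assuming the token response carries a space-delimited `scope` string (the OAuth 2.0 convention) and that your app uses the two scope names listed above. Apps configured with granular scopes will see different names. `missingScopes` is a hypothetical helper.

```javascript
// Assumption: the app uses these scope names (granular scopes differ)
const REQUIRED_SCOPES = ['user:write:admin', 'meeting:write:admin'];

/**
 * Hypothetical helper: list the required scopes the token was not granted
 * @param {Object} tokenResponse - Parsed body of the OAuth token response
 * @param {string[]} required - Scopes this workflow needs
 * @returns {string[]} Scopes that are still missing
 */
function missingScopes(tokenResponse, required = REQUIRED_SCOPES) {
  // Assumption: scopes arrive as one space-delimited string
  const granted = new Set((tokenResponse.scope || '').split(/\s+/).filter(Boolean));
  return required.filter(scope => !granted.has(scope));
}

console.log(missingScopes({ scope: 'user:write:admin' }));
// [ 'meeting:write:admin' ]
```

Abort provisioning when the returned array is non-empty, before any user is created.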

## User Action Types

| Action | Description | Activation | Best For |
|--------|-------------|------------|----------|
| `create` | Sends activation email to user | User clicks email link | Standard provisioning |
| `autoCreate` | Creates pre-activated user | Immediate | Automated systems |
| `custCreate` | Creates user without email | Manual activation | Custom workflows |
| `ssoCreate` | Creates SSO user | SSO login | Enterprise SSO |
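
All four actions share one request shape, so a single builder can cover them. This is a minimal sketch: `buildCreateUserBody` is a hypothetical helper.

```javascript
const USER_ACTIONS = ['create', 'autoCreate', 'custCreate', 'ssoCreate'];

/**
 * Hypothetical helper: build the JSON body for POST /users
 * @param {string} action - One of USER_ACTIONS
 * @param {Object} userInfo - email, firstName, lastName, optional type and password
 */
function buildCreateUserBody(action, userInfo) {
  if (!USER_ACTIONS.includes(action)) {
    throw new Error(`Unknown action: ${action}`);
  }

  const body = {
    action,
    user_info: {
      email: userInfo.email,
      type: userInfo.type || (action === 'autoCreate' ? 2 : 1),  // 2=Licensed (required for autoCreate), otherwise default to Basic
      first_name: userInfo.firstName,
      last_name: userInfo.lastName
    }
  };

  // Include the password only when one is given
  if (userInfo.password) {
    body.user_info.password = userInfo.password;
  }

  return body;
}
```

Rejecting unknown actions locally catches typos such as `autocreate` before they cost an API call.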

## Step 1: Create User

### Option A: Standard Creation (with email activation)

```javascript
const axios = require('axios');

/**
 * Create a new Zoom user
 * @param {Object} userInfo - User information
 * @param {string} accessToken - Valid OAuth access token
 * @returns {Promise<Object>} Created user details
 */
async function createUser(userInfo, accessToken) {
  try {
    const response = await axios.post(
      'https://api.zoom.us/v2/users',
      {
        action: 'create',  // Sends activation email
        user_info: {
          email: userInfo.email,
          type: userInfo.type || 1,  // 1=Basic, 2=Licensed
          first_name: userInfo.firstName,
          last_name: userInfo.lastName,
          password: userInfo.password  // Optional
        }
      },
      {
        headers: {
          'Authorization': `Bearer ${accessToken}`,
          'Content-Type': 'application/json'
        }
      }
    );
    
    return {
      id: response.data.id,
      email: response.data.email,
      first_name: response.data.first_name,
      last_name: response.data.last_name,
      type: response.data.type,
      status: 'pending'  // User needs to activate via email
    };
  } catch (error) {
    if (error.response?.status === 409) {
      throw new Error(`User ${userInfo.email} already exists`);
    }
    if (error.response?.status === 400) {
      throw new Error(`Invalid user data: ${error.response.data.message}`);
    }
    throw error;
  }
}
```
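
`createUser` treats a 409 as fatal. Provisioning jobs that may be re-run can instead reuse the existing user. The sketch below assumes the 409 means the user is already in your account and that `GET /users/{userId}` accepts an email address. `getOrCreateUser` is a hypothetical helper, and `http` is any axios-compatible client (pass `axios` itself in production).

```javascript
const USERS_URL = 'https://api.zoom.us/v2/users';

/**
 * Hypothetical helper: create the user, or fetch it if it already exists
 * @param {Object} http - axios-compatible client with post() and get()
 * @param {Object} body - POST /users body ({ action, user_info })
 * @param {string} accessToken - Valid OAuth access token
 * @returns {Promise<{user: Object, created: boolean}>}
 */
async function getOrCreateUser(http, body, accessToken) {
  const config = { headers: { 'Authorization': `Bearer ${accessToken}` } };

  try {
    const response = await http.post(USERS_URL, body, config);
    return { user: response.data, created: true };
  } catch (error) {
    // Anything other than a conflict is a real failure
    if (error.response?.status !== 409) {
      throw error;
    }

    // Assumption: 409 means the user is in this account and can be fetched by email
    const email = encodeURIComponent(body.user_info.email);
    const response = await http.get(`${USERS_URL}/${email}`, config);
    return { user: response.data, created: false };
  }
}
```

The `created` flag matters for cleanup: only delete a user that this run created.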

### Option B: Auto-Create (Immediate activation)

```javascript
/**
 * Create a pre-activated Zoom user (no email required)
 * Recommended for automated provisioning
 */
async function createUserAutoActivate(userInfo, accessToken) {
  try {
    const response = await axios.post(
      'https://api.zoom.us/v2/users',
      {
        action: 'autoCreate',  // User is immediately active
        user_info: {
          email: userInfo.email,
          type: userInfo.type || 2,  // 2=Licensed (required for autoCreate)
          first_name: userInfo.firstName,
          last_name: userInfo.lastName,
          password: userInfo.password || generateSecurePassword()
        }
      },
      {
        headers: {
          'Authorization': `Bearer ${accessToken}`,
          'Content-Type': 'application/json'
        }
      }
    );
    
    return {
      id: response.data.id,
      email: response.data.email,
      first_name: response.data.first_name,
      last_name: response.data.last_name,
      type: response.data.type,
      status: 'active'  // Ready immediately
    };
  } catch (error) {
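    handleUserCreationError(error, userInfo.email);
  }
}

/**
 * Translate common user-creation failures into readable errors (always throws)
 */
function handleUserCreationError(error, email) {
  if (error.response?.status === 409) {
    throw new Error(`User ${email} already exists`);
  }
  if (error.response?.status === 400) {
    throw new Error(`Invalid user data: ${error.response.data.message}`);
  }
  throw error;
}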

function generateSecurePassword() {
  const crypto = require('crypto');
  return crypto.randomBytes(16).toString('base64') + '!Aa1';
}
```

## Step 2: Wait for User Activation

### Option A: Polling (Simple)

```javascript
const axios = require('axios');

/**
 * Wait for user to become active by polling
 * @param {string} userId - User ID to check
 * @param {string} accessToken - OAuth token
 * @param {number} maxWaitMs - Maximum wait time (default 5 minutes)
 * @param {number} pollIntervalMs - Poll interval (default 5 seconds)
 */
async function waitForUserActivation(userId, accessToken, maxWaitMs = 300000, pollIntervalMs = 5000) {
  const startTime = Date.now();
  
  while (Date.now() - startTime < maxWaitMs) {
    const user = await getUser(userId, accessToken);
    
    if (user.status === 'active') {
      console.log(`User ${userId} is now active`);
      return user;
    }
    
    console.log(`User ${userId} status: ${user.status}, waiting...`);
    await new Promise(resolve => setTimeout(resolve, pollIntervalMs));
  }
  
  throw new Error(`User ${userId} did not activate within ${maxWaitMs}ms`);
}

async function getUser(userId, accessToken) {
  const response = await axios.get(
    `https://api.zoom.us/v2/users/${userId}`,
    {
      headers: { 'Authorization': `Bearer ${accessToken}` }
    }
  );
  return response.data;
}
```
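
With the defaults above, a user who never activates costs up to about 60 requests (300000 ms / 5000 ms). One way to reduce that is to double the interval up to a cap. This is a minimal sketch: `pollDelays`, `waitUntilActive`, and the 60-second cap are illustrative choices, and `fetchUser` is any function that resolves to the user object.

```javascript
/**
 * Hypothetical helper: doubling delays, capped, that sum to maxWaitMs
 */
function pollDelays(maxWaitMs = 300000, initialMs = 5000, capMs = 60000) {
  const delays = [];
  let elapsed = 0;
  let next = initialMs;

  while (elapsed < maxWaitMs) {
    // Never exceed the cap or the remaining time budget
    const delay = Math.min(next, capMs, maxWaitMs - elapsed);
    delays.push(delay);
    elapsed += delay;
    next *= 2;
  }
  return delays;
}

/**
 * Hypothetical helper: check once immediately, then once after each delay
 */
async function waitUntilActive(fetchUser, delays = pollDelays()) {
  for (const delay of [0, ...delays]) {
    await new Promise(resolve => setTimeout(resolve, delay));
    const user = await fetchUser();
    if (user.status === 'active') {
      return user;
    }
  }
  throw new Error('User did not activate in time');
}

console.log(pollDelays().join(', '));
// 5000, 10000, 20000, 40000, 60000, 60000, 60000, 45000
```

Calling `waitUntilActive(() => getUser(userId, accessToken))` makes at most 9 requests over the same five minutes. The trade-off is that activation may be noticed up to a minute late.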

### Option B: Webhook (Recommended for production)

```javascript
const express = require('express');
const app = express();
app.use(express.json());

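// Pending user creations, keyed by user ID.
// In-memory only: entries are lost on restart and not shared across instances.
const pendingUsers = new Map();

/**
 * Create a user, then wait for the user.activated webhook
 * Uses createUser() from Step 1, Option A
 */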
async function createUserAndWait(userInfo, accessToken) {
  // Create user
  const user = await createUser(userInfo, accessToken);
  
  // Set up promise that resolves when webhook fires
  return new Promise((resolve, reject) => {
    const timeout = setTimeout(() => {
      pendingUsers.delete(user.id);
      reject(new Error(`User ${user.id} activation timeout`));
    }, 300000); // 5 minute timeout
    
    pendingUsers.set(user.id, { resolve, reject, timeout, user });
  });
}

// Webhook handler for user activation
app.post('/webhooks/zoom', (req, res) => {
  const { event, payload } = req.body;
  
  if (event === 'user.activated') {
    const userId = payload.object.id;
    const pending = pendingUsers.get(userId);
    
    if (pending) {
      clearTimeout(pending.timeout);
      pendingUsers.delete(userId);
      pending.resolve({ ...pending.user, status: 'active' });
    }
  }
  
  res.status(200).send();
});

// Start the server so Zoom can reach the webhook endpoint
app.listen(process.env.PORT || 3000);
```
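
The handler above trusts any POST to `/webhooks/zoom`, so a forged request could mark a user as active. The following is a minimal sketch of request verification, assuming Zoom's `v0` scheme: an HMAC-SHA256 over `v0:{timestamp}:{body}` keyed with the app's secret token, sent in the `x-zm-signature` and `x-zm-request-timestamp` headers, plus the `endpoint.url_validation` challenge. Confirm these details against the current webhook docs. The function names are hypothetical.

```javascript
const crypto = require('crypto');

// Hex-encoded HMAC-SHA256 of message, keyed with the webhook secret token
function hmacHex(secret, message) {
  return crypto.createHmac('sha256', secret).update(message).digest('hex');
}

/**
 * Hypothetical helper: check the x-zm-signature header
 * Assumption: signature = "v0=" + HMAC("v0:{timestamp}:{rawBody}")
 */
function isValidZoomSignature(secret, timestamp, rawBody, signature) {
  const expected = Buffer.from(`v0=${hmacHex(secret, `v0:${timestamp}:${rawBody}`)}`);
  const received = Buffer.from(signature || '');

  // timingSafeEqual throws on length mismatch, so compare lengths first
  return expected.length === received.length && crypto.timingSafeEqual(expected, received);
}

/**
 * Hypothetical helper: JSON reply to an endpoint.url_validation event
 * Assumption: Zoom expects the plainToken echoed back with its HMAC
 */
function urlValidationResponse(secret, plainToken) {
  return { plainToken, encryptedToken: hmacHex(secret, plainToken) };
}
```

The signature covers the body as sent, so capture the raw bytes with `express.json({ verify: (req, res, buf) => { req.rawBody = buf.toString(); } })` and respond with 401 when the check fails, before touching `pendingUsers`.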

## Step 3: Create Meeting for User

```javascript
const axios = require('axios');

/**
 * Create a meeting for a specific user
 * @param {string} userId - User ID or email
 * @param {Object} meetingInfo - Meeting details
 * @param {string} accessToken - OAuth token
 */
async function createMeetingForUser(userId, meetingInfo, accessToken) {
  try {
    const response = await axios.post(
      `https://api.zoom.us/v2/users/${userId}/meetings`,
      {
        topic: meetingInfo.topic,
        type: meetingInfo.type || 2,  // 2 = Scheduled
        start_time: meetingInfo.startTime,
        duration: meetingInfo.duration || 60,
        timezone: meetingInfo.timezone || 'UTC',
        agenda: meetingInfo.agenda,
        settings: {
          host_video: true,
          participant_video: true,
          join_before_host: false,
          mute_upon_entry: true,
          waiting_room: true,
          ...meetingInfo.settings
        }
      },
      {
        headers: {
          'Authorization': `Bearer ${accessToken}`,
          'Content-Type': 'application/json'
        }
      }
    );
    
    return {
      id: response.data.id,
      topic: response.data.topic,
      start_time: response.data.start_time,
      join_url: response.data.join_url,
      start_url: response.data.start_url,
      password: response.data.password,
      host_id: response.data.host_id,
      host_email: response.data.host_email
    };
  } catch (error) {
    if (error.response?.status === 404) {
      throw new Error(`User ${userId} not found or not active`);
    }
    if (error.response?.status === 429) {
      throw new Error('Rate limit exceeded. Try again later.');
    }
    throw error;
  }
}
```
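
`startTime` and `timezone` interact, which is an easy source of meetings scheduled at the wrong hour. This sketch assumes Zoom reads `yyyy-MM-ddTHH:mm:ssZ` as UTC and reads `yyyy-MM-ddTHH:mm:ss` (no `Z`) as local time in `timezone`. `toZoomUtc` is a hypothetical helper that drops the milliseconds `toISOString()` adds.

```javascript
/**
 * Hypothetical helper: format a Date as yyyy-MM-ddTHH:mm:ssZ
 */
function toZoomUtc(date) {
  return date.toISOString().replace(/\.\d{3}Z$/, 'Z');
}

// Assumption: a trailing Z means the time is UTC
const utcMeeting = {
  topic: 'Onboarding Meeting',
  startTime: toZoomUtc(new Date(Date.UTC(2024, 1, 1, 10, 0, 0)))  // Months are 0-indexed
};

// Assumption: no trailing Z means local time in `timezone`
// 02:00 Pacific Standard Time (UTC-8) is the same instant as 10:00 UTC
const localMeeting = {
  topic: 'Onboarding Meeting',
  startTime: '2024-02-01T02:00:00',
  timezone: 'America/Los_Angeles'
};

console.log(utcMeeting.startTime);
// 2024-02-01T10:00:00Z
```

Either object can be passed as `meetingInfo` to `createMeetingForUser`.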

## Complete Chained Operation

```javascript
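const axios = require('axios');

/**
 * Complete example: create a user and schedule their first meeting
 *
 * This demonstrates skill chaining:
 * 1. zoom-rest-api (users) - Create user
 * 2. zoom-rest-api (meetings) - Create meeting
 *
 * Uses createUserAutoActivate(), waitForUserActivation(), and
 * createMeetingForUser() from Steps 1-3.
 */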

async function provisionUserWithMeeting(userInfo, meetingInfo) {
  console.log('Starting user provisioning...');
  
  // Get access token
  const accessToken = await getAccessToken();
  
  try {
    // Step 1: Create user (autoCreate for immediate activation)
    console.log(`Creating user: ${userInfo.email}`);
    const user = await createUserAutoActivate({
      email: userInfo.email,
      firstName: userInfo.firstName,
      lastName: userInfo.lastName,
      type: 2  // Licensed user
    }, accessToken);
    
    console.log(`User created: ${user.id} (status: ${user.status})`);
    
    // Step 2: Verify user is active (should be immediate with autoCreate)
    if (user.status !== 'active') {
      console.log('Waiting for user activation...');
      await waitForUserActivation(user.id, accessToken);
    }
    
    // Step 3: Create meeting for the new user
    console.log(`Creating meeting for user: ${user.id}`);
    const meeting = await createMeetingForUser(user.id, {
      topic: meetingInfo.topic || `${user.first_name}'s Meeting`,
      type: 2,
      startTime: meetingInfo.startTime || new Date(Date.now() + 3600000).toISOString(),
      duration: meetingInfo.duration || 60,
      timezone: meetingInfo.timezone || 'America/Los_Angeles'
    }, accessToken);
    
    console.log(`Meeting created: ${meeting.id}`);
    
    // Return complete provisioning result
    return {
      success: true,
      user: {
        id: user.id,
        email: user.email,
        name: `${user.first_name} ${user.last_name}`
      },
      meeting: {
        id: meeting.id,
        topic: meeting.topic,
        join_url: meeting.join_url,
        start_url: meeting.start_url,
        start_time: meeting.start_time
      }
    };
    
  } catch (error) {
    console.error('Provisioning failed:', error.message);
    
    // Cleanup: If user was created but meeting failed, optionally delete user
    // await deleteUser(user.id, accessToken);
    
    return {
      success: false,
      error: error.message
    };
  }
}

// Helper: Get access token (Server-to-Server OAuth)
async function getAccessToken() {
  const credentials = Buffer.from(
    `${process.env.ZOOM_CLIENT_ID}:${process.env.ZOOM_CLIENT_SECRET}`
  ).toString('base64');
  
  const response = await axios.post(
    `https://zoom.us/oauth/token?grant_type=account_credentials&account_id=${process.env.ZOOM_ACCOUNT_ID}`,
    null,
    { headers: { 'Authorization': `Basic ${credentials}` } }
  );
  
  return response.data.access_token;
}

// Usage
const result = await provisionUserWithMeeting(
  {
    email: 'newuser@example.com',
    firstName: 'John',
    lastName: 'Doe'
  },
  {
    topic: 'Onboarding Meeting',
    startTime: '2024-02-01T10:00:00Z',
    duration: 30
  }
);

console.log(result);
// {
//   success: true,
//   user: { id: 'abc123', email: 'newuser@example.com', name: 'John Doe' },
//   meeting: { id: '123456789', topic: 'Onboarding Meeting', join_url: '...', ... }
// }
```

## Error Handling

### Error Recovery Pattern

```javascript
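const axios = require('axios');

/**
 * Provision a user and meeting, deleting the user if meeting creation fails
 * Uses getAccessToken(), createUserAutoActivate(), and createMeetingForUser()
 * from the previous sections
 */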
async function provisionUserWithMeetingSafe(userInfo, meetingInfo) {
  const accessToken = await getAccessToken();
  let createdUser = null;
  
  try {
    // Step 1: Create user
    createdUser = await createUserAutoActivate(userInfo, accessToken);
    
    // Step 2: Create meeting
    const meeting = await createMeetingForUser(createdUser.id, meetingInfo, accessToken);
    
    return { success: true, user: createdUser, meeting };
    
  } catch (error) {
    // Rollback: Delete user if meeting creation failed
    if (createdUser && error.message.includes('meeting')) {
      console.log(`Rolling back: deleting user ${createdUser.id}`);
      try {
        await deleteUser(createdUser.id, accessToken);
      } catch (deleteError) {
        console.error('Rollback failed:', deleteError.message);
      }
    }
    
    throw error;
  }
}

// action=delete permanently removes the user
async function deleteUser(userId, accessToken) {
  await axios.delete(
    `https://api.zoom.us/v2/users/${userId}?action=delete`,
    {
      headers: { 'Authorization': `Bearer ${accessToken}` }
    }
  );
}
```
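
Once the chain grows beyond two steps, hand-written cleanup gets hard to follow. One alternative, sketched here, pairs each step with an optional undo and unwinds completed steps in reverse order. `runWithRollback` and the `{ name, run, undo }` step shape are hypothetical, not part of any Zoom SDK.

```javascript
/**
 * Hypothetical helper: run steps in order; on failure, undo completed steps in reverse
 * @param {Array<{name: string, run: Function, undo?: Function}>} steps
 * @returns {Promise<Object>} Step results keyed by step name
 */
async function runWithRollback(steps) {
  const results = {};
  const completed = [];

  try {
    for (const step of steps) {
      // Each step receives the results of the steps before it
      results[step.name] = await step.run(results);
      completed.push(step);
    }
    return results;
  } catch (error) {
    for (const step of completed.reverse()) {
      if (!step.undo) continue;
      try {
        await step.undo(results[step.name]);
      } catch (undoError) {
        // Keep unwinding even if one undo fails
        console.error(`Rollback of ${step.name} failed:`, undoError.message);
      }
    }
    throw error;  // Surface the original failure
  }
}
```

For this workflow, a `user` step would run `createUserAutoActivate` and undo with `deleteUser`, and a `meeting` step would run `createMeetingForUser` with `results.user.id`.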

### Common Errors

| Error | Cause | Solution |
|-------|-------|----------|
| 409 Conflict | A user with this email already exists | Use the existing user or a different email |
| 400 Bad Request | Invalid user data | Check the email format and required fields |
| 404 Not Found | User not found or not yet active | Verify the user ID or wait for activation |
| 429 Rate Limit | Too many requests | Implement backoff, batch operations |
| 201 but pending | User needs to activate | Use autoCreate or wait for activation |
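
The backoff suggested for 429 responses can be sketched as a wrapper around a single request. It assumes axios-style errors (`error.response.status`). `withBackoff` is a hypothetical helper, and the retry count and base delay are illustrative values rather than Zoom-specified ones.

```javascript
const sleep = ms => new Promise(resolve => setTimeout(resolve, ms));

/**
 * Hypothetical helper: retry on 429 with exponential backoff and jitter
 * @param {Function} request - Function returning a promise (e.g. an axios call)
 */
async function withBackoff(request, { maxRetries = 4, baseMs = 1000 } = {}) {
  for (let attempt = 0; ; attempt++) {
    try {
      return await request();
    } catch (error) {
      // Assumption: axios-style error shape. Only 429 is retried.
      if (error.response?.status !== 429 || attempt >= maxRetries) {
        throw error;
      }
      // baseMs, 2x, 4x, ... plus up to baseMs of jitter to spread out clients
      await sleep(baseMs * 2 ** attempt + Math.random() * baseMs);
    }
  }
}
```

Wrap the raw call, as in `withBackoff(() => axios.post(url, body, config))`. Wrapping `createMeetingForUser` would not retry, because it rethrows a 429 as a plain `Error` with no `response` property.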

## User Types Reference

| Type | Value | Description | Can Host? |
|------|-------|-------------|-----------|
| Basic | 1 | Free user | Limited |
| Licensed | 2 | Paid license | Yes |
| On-prem | 3 | On-premise deployment | Yes |
| None | 99 | No license | No |
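
Named constants make these values easier to read, and checking them locally avoids a 400 round trip. This is a minimal sketch: `validateUserInput` is a hypothetical helper, and the email pattern is only a rough sanity check.

```javascript
const USER_TYPES = { BASIC: 1, LICENSED: 2, ON_PREM: 3, NONE: 99 };

/**
 * Hypothetical helper: return a list of problems (empty when input looks valid)
 */
function validateUserInput(userInfo) {
  const problems = [];

  // Rough shape check only: something@something.something
  if (!/^[^\s@]+@[^\s@]+\.[^\s@]+$/.test(userInfo.email || '')) {
    problems.push('email is malformed');
  }
  if (!Object.values(USER_TYPES).includes(userInfo.type)) {
    problems.push(`unknown type: ${userInfo.type}`);
  }

  return problems;
}

console.log(validateUserInput({ email: 'newuser@example', type: 1 }));
// [ 'email is malformed' ]
```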

## Best Practices

1. **Use autoCreate for automation** - Avoids waiting for email activation
2. **Implement rollback logic** - Clean up if later steps fail
3. **Cache access tokens** - Tokens are valid for 1 hour
4. **Handle rate limits** - Implement exponential backoff
5. **Validate input early** - Check email format before API calls
6. **Log all operations** - Aids debugging and audit
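
Token caching (practice 3) can be sketched as a small closure. It assumes the token response includes `expires_in` in seconds, as in OAuth 2.0. `createTokenCache` and the five-minute refresh margin are illustrative, and `fetchToken` must resolve to the full response body (`response.data`), not just the `access_token` string that `getAccessToken` returns.

```javascript
const REFRESH_MARGIN_MS = 5 * 60 * 1000;  // Illustrative: refresh 5 minutes early

/**
 * Hypothetical helper: reuse a token until it is close to expiry
 * @param {Function} fetchToken - Resolves to { access_token, expires_in }
 * @param {Function} now - Clock in milliseconds (injectable for testing)
 * @returns {Function} Async function that resolves to a valid access token
 */
function createTokenCache(fetchToken, now = Date.now) {
  let token = null;
  let refreshAt = 0;

  return async function getCachedToken() {
    if (token && now() < refreshAt) {
      return token;
    }
    const data = await fetchToken();
    token = data.access_token;
    // Assumption: expires_in is expressed in seconds
    refreshAt = now() + data.expires_in * 1000 - REFRESH_MARGIN_MS;
    return token;
  };
}
```

Create the cache once at startup and call the returned function before each request. The margin keeps a token from expiring partway through a multi-step chain.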

## Related Use Cases

- **[Authorization Patterns](../references/authorization-patterns.md)** - RBAC, permission validation, and scope checking for multi-step workflows
- **[Meeting Automation](meeting-automation.md)** - More meeting management patterns
- **[Meeting Details with Events](meeting-details-with-events.md)** - Track meeting events
- **[Recording & Transcription](recording-transcription.md)** - Handle recordings

## Resources

- **Users API**: https://developers.zoom.us/docs/api/rest/reference/zoom-api/methods/#tag/Users
- **Meetings API**: https://developers.zoom.us/docs/api/rest/reference/zoom-api/methods/#tag/Meetings
- **User Types**: https://developers.zoom.us/docs/api/rest/reference/zoom-api/methods/#operation/userCreate
