# BYOS (Bring Your Own Storage)

BYOS is a Video SDK feature that saves cloud recordings **directly** to your Amazon S3 bucket, so you never have to download them from Zoom and re-upload them.

> **Official docs:** https://developers.zoom.us/docs/build/storage/

## How BYOS Works

```
┌─────────────────┐                    ┌─────────────────┐
│   Video SDK     │                    │    Your AWS     │
│    Session      │   Direct Upload    │    S3 Bucket    │
│                 │ ──────────────────►│                 │
│  Recording...   │   (via IAM role    │  .mp4 .m4a .txt │
│                 │    or access key)  │                 │
└─────────────────┘                    └─────────────────┘
```

## BYOS vs Recording Download Pipeline

| Aspect | BYOS (Video SDK) | Recording Download Pipeline |
|--------|------------------|----------------------------|
| How it works | Zoom writes directly to your S3 | You download from Zoom, upload to S3 |
| Products | Video SDK only | Zoom Meetings |
| When the transfer happens | During recording | After recording completes |
| Your infrastructure | Just S3 bucket + credentials | Webhook server + download code |
| Bandwidth cost | None (direct to S3) | You pay for download |

## Prerequisites

- Video SDK account with **Cloud Recording add-on plan** (Universal Credit plans include this)
- AWS account with administrator access
- Amazon S3 bucket

## S3 File Path Structure

BYOS recordings are stored at:

```
Buckets/{bucketName}/cmr/byos/{YYYY}/{MM}/{DD}/{GUID}/cmr_byos/
```
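Because the path is partitioned by date, one day's recordings can be listed with a single prefix. This is a minimal sketch, assuming `Buckets/{bucketName}/` identifies the bucket and the object keys themselves start at `cmr/byos/`. The function names are hypothetical helpers.

```bash
# Hypothetical helper: turn YYYY-MM-DD into that day's BYOS key prefix.
# Assumption: object keys start at cmr/byos/ (the bucket name is not in the key).
byos_day_prefix() {
  printf 'cmr/byos/%s/\n' "$(printf '%s' "$1" | tr '-' '/')"
}

# Hypothetical helper: list every object stored under that day's prefix.
list_byos_day() {
  local bucket="$1" day="$2"
  aws s3 ls "s3://${bucket}/$(byos_day_prefix "$day")" --recursive
}
```

Usage: `list_byos_day your_bucket_name 2024-05-01`.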

## Setup

### Step 1: Create S3 Bucket

Create a private S3 bucket with "Block all public access" enabled.
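The same setup can be scripted with the AWS CLI. A minimal sketch, assuming the CLI is configured with credentials that can create buckets; `create_byos_bucket` is a hypothetical helper name.

```bash
# Hypothetical helper: create a bucket and block all public access to it.
create_byos_bucket() {
  local bucket="$1" region="$2"

  if [ "$region" = "us-east-1" ]; then
    # us-east-1 is the default location and takes no LocationConstraint.
    aws s3api create-bucket --bucket "$bucket" --region "$region" || return 1
  else
    aws s3api create-bucket --bucket "$bucket" --region "$region" \
      --create-bucket-configuration "LocationConstraint=${region}" || return 1
  fi

  # These four settings together match the console's "Block all public access".
  aws s3api put-public-access-block --bucket "$bucket" --region "$region" \
    --public-access-block-configuration \
    "BlockPublicAcls=true,IgnorePublicAcls=true,BlockPublicPolicy=true,RestrictPublicBuckets=true"
}
```

Usage: `create_byos_bucket your_bucket_name us-west-2`. Keep the bucket name and region handy for the Zoom portal.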

### Step 2: Enable BYOS in Zoom Portal

1. Sign in to the **Developer account web portal**
2. Navigate to **Account Settings** → **General** → **Communications Content Storage Location**
3. Toggle **Bring Your Own Storage** on
4. Click **Manage Storage** → **Add Storage**

### Step 3: Choose Authentication Method

#### Option A: AWS Access Key (Simpler)

1. Enter your **Access Key ID** and **Access Secret Key**
2. Zoom encrypts these values
3. Click **Save**
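A dedicated IAM user keeps this key scoped to the recording bucket. The sketch below attaches an S3 policy for that bucket, which you saved to a local JSON file. The user name, policy name, and function name are hypothetical.

```bash
# Hypothetical helper: create a bucket-scoped IAM user and print a new key pair.
# $1 is a JSON file holding the S3 policy for the bucket.
create_byos_access_key() {
  local policy_file="$1" user="zoom-byos-writer"   # hypothetical user name

  aws iam create-user --user-name "$user" > /dev/null || return 1

  # Attach the policy inline so it applies to this user only.
  aws iam put-user-policy --user-name "$user" \
    --policy-name ZoomByosS3Access \
    --policy-document "file://${policy_file}" || return 1

  # AWS returns the secret only at creation time.
  aws iam create-access-key --user-name "$user" \
    --query 'AccessKey.[AccessKeyId,SecretAccessKey]' --output text
}
```

Paste the two printed values into the portal, and avoid leaving them in logs or shared terminals.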

#### Option B: Cross Account Access (More Secure)

1. **Enter Your ARN** (the ARN of the IAM role Zoom will assume) in this format:
   ```
   arn:aws:iam::YOUR_AWS_ACCOUNT_ID:role/ZoomArchivingRole
   ```

2. **Get Your Zoom Account ID** from the help text below the ARN field, or via the [Get Account Settings API](https://developers.zoom.us/docs/api/accounts/#tag/accounts/get/accounts/{accountId}/settings)

3. **Create an IAM Policy** with these permissions and attach it to the role, replacing `your_bucket_name` with your bucket's name:

```json
{
  "Version": "2012-10-17",
  "Statement": [
    {
      "Sid": "S3BucketList",
      "Effect": "Allow",
      "Action": [
        "s3:ListBucket",
        "s3:GetBucketLocation"
      ],
      "Resource": "arn:aws:s3:::your_bucket_name"
    },
    {
      "Sid": "S3ObjectAccess",
      "Effect": "Allow",
      "Action": [
        "s3:GetObject",
        "s3:PutObject",
        "s3:DeleteObject"
      ],
      "Resource": "arn:aws:s3:::your_bucket_name/*"
    }
  ]
}
```

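4. **Create a Trust Relationship** for the IAM role, replacing `Zoom_ARN` with Zoom's AWS principal ARN and `YOUR_ZOOM_ACCOUNT_ID` with the ID from step 2: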

```json
{
  "Version": "2012-10-17",
  "Statement": [
    {
      "Effect": "Allow",
      "Principal": {
        "AWS": "Zoom_ARN"
      },
      "Action": "sts:AssumeRole",
      "Condition": {
        "StringEquals": {
          "sts:ExternalId": "YOUR_ZOOM_ACCOUNT_ID"
        }
      }
    }
  ]
}
```
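The AWS side of these steps can be sketched as one function. It assumes both JSON documents are saved locally with their placeholders filled in. The role name comes from the ARN format in step 1; the inline policy name and function name are hypothetical.

```bash
# Hypothetical helper: create the role Zoom assumes, then print its ARN.
# Assumption: $1 = trust relationship JSON file, $2 = S3 policy JSON file.
create_zoom_role() {
  local trust_file="$1" policy_file="$2" role="ZoomArchivingRole"

  # The trust policy controls who may assume the role.
  aws iam create-role --role-name "$role" \
    --assume-role-policy-document "file://${trust_file}" > /dev/null || return 1

  # The permissions policy controls what the role may do once assumed.
  aws iam put-role-policy --role-name "$role" \
    --policy-name ZoomByosS3Access \
    --policy-document "file://${policy_file}" || return 1

  aws iam get-role --role-name "$role" --query 'Role.Arn' --output text
}
```

Usage: `create_zoom_role trust.json s3-policy.json`. The printed ARN should match the one entered in the portal.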

### Step 4: Verify Configuration

Zoom performs HTTP PUT, GET, and LIST operations against your bucket to validate credentials.
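You can approximate that check yourself to see which operation fails. This is a rough stand-in, not Zoom's actual validation: it assumes the AWS CLI is using the same access key you gave Zoom (Option A), and the probe object name and function name are hypothetical.

```bash
# Hypothetical helper: try PUT, GET, and LIST, and report each result.
# Assumption: the CLI is running with the credentials under test.
check_bucket_access() {
  local bucket="$1" key="byos-access-check.txt" status=0 tmp
  tmp="$(mktemp -d)"
  echo "byos check" > "${tmp}/up.txt"

  if aws s3api put-object --bucket "$bucket" --key "$key" --body "${tmp}/up.txt" > /dev/null
  then echo "PUT ok"; else echo "PUT failed"; status=1; fi

  if aws s3api get-object --bucket "$bucket" --key "$key" "${tmp}/down.txt" > /dev/null
  then echo "GET ok"; else echo "GET failed"; status=1; fi

  if aws s3api list-objects-v2 --bucket "$bucket" --prefix "$key" > /dev/null
  then echo "LIST ok"; else echo "LIST failed"; status=1; fi

  # Best-effort cleanup of the probe object and the temp files.
  aws s3api delete-object --bucket "$bucket" --key "$key" > /dev/null || true
  rm -rf "$tmp"
  return "$status"
}
```

A failed PUT also makes the GET fail, so fix the first failure reported.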

### Step 5: Test

Record a Video SDK session and verify recordings appear in your S3 bucket.
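Polling the `cmr/byos/` prefix is one way to automate this check. A minimal sketch; the function name and the retry defaults are hypothetical.

```bash
# Hypothetical helper: poll until a recording file appears under the cmr/byos/ prefix.
wait_for_recording() {
  local bucket="$1" attempts="${2:-20}" interval="${3:-30}" i=1 prefix
  prefix="cmr/byos/"

  while [ "$i" -le "$attempts" ]; do
    # grep prints the matching files and succeeds only if there is at least one.
    if aws s3 ls "s3://${bucket}/${prefix}" --recursive | grep -E '\.(mp4|m4a|txt)$'; then
      return 0
    fi
    sleep "$interval"
    i=$((i + 1))
  done

  echo "No recording files found under ${prefix}" >&2
  return 1
}
```

Earlier recordings also match, so check the timestamps in the output if the bucket is already in use.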

## Managing Storage Locations

- **Multiple locations:** You can add multiple storage locations, but only one can be the default
- **Switch default:** Use the ellipsis menu to change the default location
- **Delete:** You cannot delete your only storage location; add another one first

### Via API

Use the [Video SDK BYOS Storage APIs](https://developers.zoom.us/docs/api/video-sdk/#tag/byos-storage):

| Endpoint | Description |
|----------|-------------|
| `GET /v2/videosdk/byos/storage` | List storage locations |
| `POST /v2/videosdk/byos/storage` | Add storage location |
| `DELETE /v2/videosdk/byos/storage/{storageId}` | Delete storage location |
| `PATCH /v2/videosdk/byos/storage/{storageId}` | Update storage location |
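The list and delete endpoints take no request body, so they can be sketched with `curl`. The paths are taken from the table; the `https://api.zoom.us` host, bearer-token authentication, the `ZOOM_API_TOKEN` variable, and the function names are assumptions. Confirm paths and auth against the linked API reference.

```bash
# Hypothetical helper: send a request to the BYOS storage endpoint.
# Assumptions: api.zoom.us host and a bearer token in ZOOM_API_TOKEN.
byos_request() {
  local method="$1" suffix="${2:-}"
  curl --silent --show-error --fail \
    --request "$method" \
    --header "Authorization: Bearer ${ZOOM_API_TOKEN:?set ZOOM_API_TOKEN first}" \
    "https://api.zoom.us/v2/videosdk/byos/storage${suffix}"
}

# List storage locations.
list_storage_locations() { byos_request GET; }

# Delete one storage location by its storageId.
delete_storage_location() { byos_request DELETE "/${1:?storageId required}"; }
```

`POST` and `PATCH` are left out because their request fields should come from the API reference.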

## Managing Recordings

Use the [Cloud Recording APIs](https://developers.zoom.us/docs/api/video-sdk/#tag/cloud-recording) to manage, play, and download BYOS recordings.

**Important:** Cloud recordings have two components:

| Component | Location | Managed by |
|-----------|----------|------------|
| Metadata | Zoom (portal) | Zoom APIs / Web Portal |
| Recording files | Your S3 bucket | You / AWS |

## Web Portal Limitations

The Zoom web portal manages only **metadata**, not S3 files:

- **Delete in portal** → Removes the metadata only; the S3 files remain
- **Trash recovery** → Restoring the metadata within 30 days re-enables playback
- **After 30 days** → The metadata is permanently deleted and portal playback stops; the files remain in S3

**Recommendation:** Use APIs for full control over BYOS recordings.
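Since a portal delete leaves the files in your bucket, one option is to remove them on the AWS side. A minimal sketch that removes the files under one `{GUID}` folder of the path shown above; the function name and `--confirm` argument are hypothetical.

```bash
# Hypothetical helper: delete the files under one {GUID} folder from S3 (dry run by default).
# Keys follow cmr/byos/{YYYY}/{MM}/{DD}/{GUID}/...
delete_recording_files() {
  local bucket="$1" day="$2" guid="$3" confirm="${4:-}" target

  # An empty segment would point the delete at the wrong prefix, so refuse it.
  if [ -z "$bucket" ] || [ -z "$day" ] || [ -z "$guid" ]; then
    echo "usage: delete_recording_files BUCKET YYYY/MM/DD GUID [--confirm]" >&2
    return 2
  fi

  target="s3://${bucket}/cmr/byos/${day}/${guid}/"
  if [ "$confirm" = "--confirm" ]; then
    aws s3 rm "$target" --recursive
  else
    aws s3 rm "$target" --recursive --dryrun   # prints what would be deleted
  fi
}
```

On a versioned bucket, `aws s3 rm` adds delete markers and the older object versions stay in the bucket.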

## Effects of Disabling BYOS

| Action | Metadata | S3 Files |
|--------|----------|----------|
| Toggle BYOS off | Deleted from Recordings page | Unaffected |
| Delete storage location | Deleted from Recordings page | Unaffected |

**Warning:** Both actions permanently remove metadata. Re-adding the same storage location won't restore playback in the portal.

## Troubleshooting

### Verify Storage Location

1. Click **Manage Storage**
2. Open the **ellipsis** menu → **Verify**

This tests the region, bucket, and credentials.

### Check AWS CloudTrail

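Look for `AssumeRole` or `PutObject` errors. `lookup-events` returns management events such as `AssumeRole`; `PutObject` is an S3 data event, so it is recorded only if a trail has data event logging enabled for the bucket: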

```bash
aws cloudtrail lookup-events \
  --lookup-attributes AttributeKey=EventName,AttributeValue=AssumeRole
```
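That lookup returns every `AssumeRole` event in the region. The sketch below narrows it to the Zoom role and turns on object-level logging so `PutObject` calls reach a trail. It assumes the role is named `ZoomArchivingRole` and that a trail already exists; the function names are hypothetical.

```bash
# Hypothetical helper: keep only AssumeRole events that mention the Zoom role.
# Assumption: the role is named ZoomArchivingRole.
zoom_assume_role_events() {
  local region="$1"
  # The inner brackets make text output print one event per line.
  aws cloudtrail lookup-events --region "$region" \
    --lookup-attributes AttributeKey=EventName,AttributeValue=AssumeRole \
    --query 'Events[].[CloudTrailEvent]' --output text \
    | grep -F 'role/ZoomArchivingRole'
}

# Hypothetical helper: log S3 object-level events for the bucket on a trail.
# This call replaces the trail's existing event selectors.
log_bucket_data_events() {
  local trail="$1" bucket="$2" selectors
  selectors="$(printf '[{"ReadWriteType":"All","IncludeManagementEvents":true,"DataResources":[{"Type":"AWS::S3::Object","Values":["arn:aws:s3:::%s/"]}]}]' "$bucket")"
  aws cloudtrail put-event-selectors --trail-name "$trail" --event-selectors "$selectors"
}
```

Data events are billed separately and are delivered to the trail's log destination.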

### Common Issues

| Issue | Cause | Fix |
|-------|-------|-----|
| Upload fails | Invalid credentials | Verify access key or IAM role |
| Permission denied | Missing S3 permissions | Check IAM policy has all required actions |
| Bucket not found | Wrong region/name | Verify bucket name and region match exactly |
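The last two rows can be checked from the AWS CLI. A minimal sketch that uses the IAM policy simulator for the five actions in the Option B policy and asks S3 for the bucket's region; the function names are hypothetical.

```bash
# Hypothetical helper: print allowed/denied for each required action.
# $1 is the ARN of the IAM role or user that Zoom uses.
simulate_byos_permissions() {
  local principal_arn="$1" bucket="$2"
  local query='EvaluationResults[].[EvalActionName,EvalDecision]'

  # Bucket-level actions are evaluated against the bucket ARN.
  aws iam simulate-principal-policy --policy-source-arn "$principal_arn" \
    --action-names s3:ListBucket s3:GetBucketLocation \
    --resource-arns "arn:aws:s3:::${bucket}" --query "$query" --output text

  # Object-level actions are evaluated against a sample key (hypothetical name).
  aws iam simulate-principal-policy --policy-source-arn "$principal_arn" \
    --action-names s3:GetObject s3:PutObject s3:DeleteObject \
    --resource-arns "arn:aws:s3:::${bucket}/cmr/byos/sample" --query "$query" --output text
}

# Hypothetical helper: print the bucket's region.
bucket_region() {
  local location
  location="$(aws s3api get-bucket-location --bucket "$1" \
    --query LocationConstraint --output text)" || return 1
  # us-east-1 buckets have a null constraint, which text output prints as "None".
  if [ "$location" = "None" ]; then echo "us-east-1"; else echo "$location"; fi
}
```

The simulation does not fetch the bucket policy, so a deny there can still block uploads that the simulator reports as allowed.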

## Security Best Practices

1. **Use Cross Account Access** instead of access keys when possible
2. **Set External ID** to your Zoom account ID (prevents the confused deputy problem, where another Zoom customer could point Zoom at your role)
3. **Enable S3 encryption** (SSE-S3 or SSE-KMS)
4. **Enable bucket versioning** for recovery
5. **Audit IAM roles** regularly for least privilege
6. **Delete during off-peak hours** to avoid incomplete uploads
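Items 3 and 4 can be applied with two AWS CLI calls. A minimal sketch that picks SSE-S3; `harden_byos_bucket` is a hypothetical helper name.

```bash
# Hypothetical helper: set default SSE-S3 encryption and enable versioning.
harden_byos_bucket() {
  local bucket="$1"

  # AES256 selects SSE-S3 (keys managed by S3).
  aws s3api put-bucket-encryption --bucket "$bucket" \
    --server-side-encryption-configuration \
    '{"Rules":[{"ApplyServerSideEncryptionByDefault":{"SSEAlgorithm":"AES256"}}]}' || return 1

  # Versioning keeps prior object versions after an overwrite or delete.
  aws s3api put-bucket-versioning --bucket "$bucket" \
    --versioning-configuration Status=Enabled
}
```

With SSE-KMS and a customer managed key, the role or user Zoom uses also needs KMS permissions on that key (`kms:GenerateDataKey` for uploads, `kms:Decrypt` for reads), which the Option B policy does not include.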

## Resources

- **BYOS Overview:** https://developers.zoom.us/docs/build/storage/
- **Get Started:** https://developers.zoom.us/docs/build/storage-get-started/
- **Manage Storage:** https://developers.zoom.us/docs/build/storage-manage/
- **BYOS Storage APIs:** https://developers.zoom.us/docs/api/video-sdk/#tag/byos-storage
- **Cloud Recording APIs:** https://developers.zoom.us/docs/api/video-sdk/#tag/cloud-recording
