# Virtual Agent Campaign Web and Mobile Wrapper

Use this flow when you want a single Virtual Agent campaign strategy to serve both your website and your native mobile WebView wrappers.

## When to Use

- You already run a campaign-based web embed and need the same behavior on mobile.
- You need native app callbacks for exit or support handoff while keeping the bot logic on the web.
- You want to avoid rebuilding the bot UI natively on each platform.
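
To illustrate how bot logic can stay on the web while native apps receive callbacks, here is a minimal sketch of a page-side bridge helper. It relies on the standard WebView mechanisms (an object exposed through `addJavascriptInterface` on Android, `window.webkit.messageHandlers` on iOS). The names `NativeBridge`, `nativeBridge`, `sendToNative`, and the message shapes are hypothetical, not Zoom SDK APIs.

```typescript
// Hypothetical message contract shared by the page and both native apps.
type BridgeMessage =
  | { type: "exit" }
  | { type: "command"; name: string }
  | { type: "support_handoff"; detail: unknown };

// The parts of `window` this sketch inspects. Handler names are assumptions.
interface BridgeHost {
  // Android: object registered with addJavascriptInterface(obj, "NativeBridge").
  NativeBridge?: { postMessage(json: string): void };
  // iOS: WKScriptMessageHandler registered under the name "nativeBridge".
  webkit?: {
    messageHandlers?: { nativeBridge?: { postMessage(body: string): void } };
  };
}

type BridgeTransport = "android" | "ios" | "web";

// Serializes the message once and sends it through whichever bridge exists.
// Returns the transport used; "web" means no native host was found.
function sendToNative(host: BridgeHost, message: BridgeMessage): BridgeTransport {
  const json = JSON.stringify(message);
  if (host.NativeBridge) {
    host.NativeBridge.postMessage(json);
    return "android";
  }
  const iosHandler = host.webkit?.messageHandlers?.nativeBridge;
  if (iosHandler) {
    iosHandler.postMessage(json);
    return "ios";
  }
  return "web";
}
```

In the page, a call might look like `sendToNative(window as unknown as BridgeHost, { type: "exit" })`. Sending a JSON string on both platforms keeps one payload format to parse, and the `"web"` result lets the page fall back to its normal browser behavior.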

## Skill Chain

1. [virtual-agent](../../virtual-agent/SKILL.md)
2. [virtual-agent/web](../../virtual-agent/web/SKILL.md)
3. [virtual-agent/android](../../virtual-agent/android/SKILL.md) or [virtual-agent/ios](../../virtual-agent/ios/SKILL.md)
4. [contact-center](../../contact-center/SKILL.md)

## Typical Flow

1. Configure campaign targeting and publish the bot flow.
2. Validate web behavior using the campaign controls and event listeners.
3. Load the same campaign URL in the Android and iOS WebView containers.
4. Inject JavaScript bridge handlers for exit, common commands, and `support_handoff`.
5. Apply the same URL governance rules (`_self`, `_blank`, `window.open`) on every platform.
6. Release with shared monitoring of engagement start and end metrics.
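
One way to keep step 5 consistent is to express the URL rules as a single pure function and mirror it in each native navigation callback. This is a sketch under assumed policy choices (HTTPS only, an allowlist for in-place navigation, new-window requests sent to the system browser); `decideNavigation` and its types are hypothetical names.

```typescript
type NavDecision = "load-in-webview" | "open-externally" | "block";

// Hypothetical description of a navigation attempt raised by the page.
interface NavRequest {
  url: string;
  source: "_self" | "_blank" | "window.open";
}

// Assumed policy: adjust the rules to match your own governance requirements.
function decideNavigation(
  request: NavRequest,
  allowedHosts: ReadonlySet<string>,
): NavDecision {
  let parsed: URL;
  try {
    parsed = new URL(request.url);
  } catch {
    return "block"; // Not a valid absolute URL.
  }

  // Reject http:, javascript:, custom schemes, and anything else non-HTTPS.
  if (parsed.protocol !== "https:") return "block";

  // New-window requests leave the WebView so the chat session stays loaded.
  if (request.source !== "_self") return "open-externally";

  // Same-window navigation stays in the WebView only for allowlisted hosts.
  return allowedHosts.has(parsed.hostname) ? "load-in-webview" : "open-externally";
}
```

Matching on the parsed `hostname` rather than a string prefix avoids accepting lookalike URLs such as `https://example.com.evil.test/`. If the bot links to `tel:` or `mailto:` targets, the scheme check would need explicit exceptions.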

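For step 6, a small tracker can pair engagement start and end signals into one record format for all platforms. This minimal sketch assumes each engagement has a stable ID and that your event listeners call `start` and `end`; `EngagementTracker` and the record fields are hypothetical, not part of the Zoom SDK.

```typescript
type ClientPlatform = "web" | "android" | "ios";

// Hypothetical metric record sent to a shared monitoring backend.
interface EngagementRecord {
  id: string;
  platform: ClientPlatform;
  durationMs: number;
}

class EngagementTracker {
  // Engagements that have started but not yet ended, keyed by ID.
  private readonly active = new Map<
    string,
    { platform: ClientPlatform; startedAt: number }
  >();

  // Keeps the first start time if the same ID is reported more than once.
  start(id: string, platform: ClientPlatform, nowMs: number): void {
    if (!this.active.has(id)) {
      this.active.set(id, { platform, startedAt: nowMs });
    }
  }

  // Returns a record for a known ID, or undefined for an unmatched end.
  end(id: string, nowMs: number): EngagementRecord | undefined {
    const entry = this.active.get(id);
    if (!entry) return undefined;
    this.active.delete(id);
    return { id, platform: entry.platform, durationMs: nowMs - entry.startedAt };
  }

  // Number of engagements still waiting for an end signal.
  get activeCount(): number {
    return this.active.size;
  }
}
```

Passing timestamps in as arguments keeps the tracker easy to test. A steadily growing `activeCount` on one platform may indicate that its wrapper is dropping end events.
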
## References

- [Virtual Agent Root Skill](../../virtual-agent/SKILL.md)
- [Web Lifecycle and Events](../../virtual-agent/web/concepts/lifecycle-and-events.md)
- [Android JS Bridge Patterns](../../virtual-agent/android/examples/js-bridge-patterns.md)
- [iOS JS Bridge Patterns](../../virtual-agent/ios/examples/js-bridge-patterns.md)
