# Virtual Agent Knowledge Base Sync Pipeline

Use this flow when knowledge content lives outside Zoom and must stay synchronized for Virtual Agent responses.

## When to Use

- Your source-of-truth knowledge base (KB) lives in an external CMS.
- Web sync alone cannot capture your content structure.
- You need repeatable, automated ingestion and updates.

## Skill Chain

1. [virtual-agent](../../virtual-agent/SKILL.md)
2. [zoom-rest-api](../../rest-api/SKILL.md)
3. [zoom-oauth](../../oauth/SKILL.md)
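
The OAuth link in this chain supplies the access token that the REST calls need. The minimal sketch below requests a Server-to-Server OAuth token, assuming the `https://zoom.us/oauth/token` endpoint, the `account_credentials` grant type, and an `access_token` field in the response; confirm these against the OAuth skill. The function names are hypothetical.

```python
import base64
import json
import urllib.parse
import urllib.request

# Assumption: token endpoint for Server-to-Server OAuth apps.
TOKEN_URL = "https://zoom.us/oauth/token"


def build_token_request(
    account_id: str, client_id: str, client_secret: str
) -> urllib.request.Request:
    """Hypothetical helper: build (but do not send) the token request."""
    # The client credentials travel as HTTP Basic auth.
    credentials = base64.b64encode(f"{client_id}:{client_secret}".encode()).decode()
    # Assumption: grant type and account ID are sent as a form-encoded body.
    body = urllib.parse.urlencode(
        {"grant_type": "account_credentials", "account_id": account_id}
    ).encode()
    return urllib.request.Request(
        TOKEN_URL,
        data=body,
        headers={
            "Authorization": f"Basic {credentials}",
            "Content-Type": "application/x-www-form-urlencoded",
        },
        method="POST",
    )


def fetch_access_token(account_id: str, client_id: str, client_secret: str) -> str:
    """Hypothetical helper: send the request and return the bearer token."""
    request = build_token_request(account_id, client_id, client_secret)
    with urllib.request.urlopen(request, timeout=30) as response:
        # Assumption: the JSON response carries an "access_token" field.
        return json.load(response)["access_token"]
```

Building the request separately from sending it lets you check headers and body without network access. Load the credentials from environment variables or a secret store rather than from source control.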

## Typical Flow

1. Choose a sync mode: web sync (sitemap, link discovery, or manual URLs) or a custom API connector.
2. Configure a Server-to-Server (S2S) OAuth app with the required scopes.
3. Pull content from the external source and transform it to the KB article schema.
4. Upsert articles, tags, and categories into the Virtual Agent knowledge base.
5. Reconcile stale entries (articles removed from the source) and monitor sync errors.
6. Re-run the sync on your release cadence.
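
Steps 3 through 6 can be sketched as a single repeatable job. This is a minimal sketch, assuming each CMS record has a stable `id` and that content hashing is an acceptable way to detect changes. The CMS field names, the `Article` shape, and `InMemoryKB` are hypothetical stand-ins, not the Virtual Agent API or its article schema.

```python
import hashlib
import json
from dataclasses import dataclass, field


@dataclass(frozen=True)
class Article:
    """Hypothetical article shape; map it to the real KB schema."""
    external_id: str
    title: str
    body: str
    category: str
    tags: tuple[str, ...]

    def fingerprint(self) -> str:
        # Hash the content fields so unchanged articles can be skipped.
        payload = json.dumps([self.title, self.body, self.category, self.tags])
        return hashlib.sha256(payload.encode()).hexdigest()


def to_article(record: dict) -> Article:
    """Transform a CMS record (field names are assumptions) into an Article."""
    return Article(
        external_id=record["id"],
        title=record["title"].strip(),
        body=record["body"].strip(),
        category=record.get("category", "general"),  # assumed default
        tags=tuple(sorted(set(record.get("tags", [])))),  # order-independent
    )


class InMemoryKB:
    """Hypothetical stand-in for a client that would call the REST API."""

    def __init__(self) -> None:
        self.articles: dict[str, Article] = {}

    def fingerprints(self) -> dict[str, str]:
        return {key: a.fingerprint() for key, a in self.articles.items()}

    def upsert(self, article: Article) -> None:
        self.articles[article.external_id] = article

    def delete(self, external_id: str) -> None:
        del self.articles[external_id]


@dataclass
class SyncReport:
    upserted: list[str] = field(default_factory=list)
    unchanged: list[str] = field(default_factory=list)
    removed: list[str] = field(default_factory=list)
    errors: list[str] = field(default_factory=list)


def sync(records: list[dict], kb: InMemoryKB) -> SyncReport:
    report = SyncReport()
    existing = kb.fingerprints()
    seen: set[str] = set()
    for record in records:
        try:
            article = to_article(record)
            seen.add(article.external_id)
            if existing.get(article.external_id) == article.fingerprint():
                report.unchanged.append(article.external_id)
            else:
                kb.upsert(article)
                report.upserted.append(article.external_id)
        except Exception as exc:  # record the failure and keep syncing
            report.errors.append(f"{record.get('id')}: {exc!r}")
    # Remove stale entries only after a non-empty, error-free pull.
    if records and not report.errors:
        for stale_id in sorted(existing.keys() - seen):
            kb.delete(stale_id)
            report.removed.append(stale_id)
    return report


kb = InMemoryKB()
source = [
    {"id": "a1", "title": "Reset password", "body": "Steps", "tags": ["auth"]},
    {"id": "a2", "title": "Billing FAQ", "body": "Answers"},
]
first = sync(source, kb)
second = sync(source[:1], kb)  # a2 was removed from the source
print(first.upserted)                    # ['a1', 'a2']
print(second.unchanged, second.removed)  # ['a1'] ['a2']
```

Because unchanged articles are skipped, repeated runs against the same source make no further writes. Skipping removal after an empty or partly failed pull keeps a CMS outage or a malformed record from deleting valid articles.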

## References

- [Virtual Agent Environment Variables](../../virtual-agent/references/environment-variables.md)
- [Virtual Agent Troubleshooting](../../virtual-agent/troubleshooting/common-drift-and-breaks.md)
- [REST API Skill](../../rest-api/SKILL.md)
