# Web SDK Embedding

Embed Zoom SDKs in iframes with proper cross-origin configuration.

## Overview

Configure your web application to embed the Zoom Meeting SDK or Video SDK, including iframe setup, cross-origin isolation headers (COOP/COEP), CORS, media permissions, and messaging between the parent page and the iframe.

## Skills Needed

- **zoom-meeting-sdk** (Web)
- **zoom-video-sdk** (Web)

## Embedding Options

| Option | Description |
|--------|-------------|
| Same-origin | SDK loaded in main page |
| iframe (same-origin) | SDK in iframe with the same scheme, host, and port as the parent |
| iframe (cross-origin) | SDK in iframe whose scheme, host, or port differs from the parent |
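
Browsers decide which row applies by comparing origins, so a subdomain counts as cross-origin. A minimal sketch of that comparison; `getEmbeddingMode` and `meet.your-app.com` are hypothetical names used for illustration:

```javascript
// Hypothetical helper: map a page URL and optional iframe URL to a table row
function getEmbeddingMode(pageUrl, frameUrl) {
  if (!frameUrl) return 'same-origin'; // no iframe: SDK runs in the main page
  const page = new URL(pageUrl);
  const frame = new URL(frameUrl, pageUrl); // resolves relative src values
  return page.origin === frame.origin
    ? 'iframe (same-origin)'
    : 'iframe (cross-origin)';
}

console.log(getEmbeddingMode('https://your-app.com/', '/meeting-page'));
// iframe (same-origin)
console.log(getEmbeddingMode('https://your-app.com/', 'https://meet.your-app.com/'));
// iframe (cross-origin)
```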

## Required Headers

For cross-origin embedding with SharedArrayBuffer:

```
Cross-Origin-Opener-Policy: same-origin
Cross-Origin-Embedder-Policy: require-corp
```
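
A proxy or CDN can drop these headers, so it helps to check the deployed response. A minimal sketch, assuming an object with a `get(name)` method such as the `headers` of a `fetch` response; `findIsolationProblems` is a hypothetical helper:

```javascript
// Hypothetical helper: list the isolation headers that are missing or wrong
function findIsolationProblems(headers) {
  const required = {
    'cross-origin-opener-policy': 'same-origin',
    'cross-origin-embedder-policy': 'require-corp'
  };
  return Object.entries(required)
    .filter(([name, expected]) => {
      // Ignore parameters such as `; report-to="..."`
      const actual = (headers.get(name) ?? '').split(';')[0].trim();
      return actual !== expected;
    })
    .map(([name, expected]) => `${name} should be ${expected}`);
}

// A Map stands in for response.headers here
const sample = new Map([['cross-origin-opener-policy', 'same-origin']]);
console.log(findIsolationProblems(sample));
```

Run it server-side (for example with `fetch` in Node.js 18+), since browsers hide most headers of cross-origin responses from scripts.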

## iframe Configuration

```html
<iframe
  src="https://your-zoom-app.com/meeting"
  allow="camera; microphone; display-capture"
  sandbox="allow-scripts allow-same-origin allow-forms"
></iframe>
```
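
The `allow` attribute can only delegate features the parent page is itself allowed to delegate. If the parent sends a restrictive `Permissions-Policy` header, the iframe's origin has to be listed there too. A minimal sketch that builds such a value; `buildPermissionsPolicy` is a hypothetical helper, and browser support for the header varies:

```javascript
// Hypothetical helper: allow each feature for the parent (self) and the iframe origin
function buildPermissionsPolicy(features, frameOrigin) {
  return features
    .map((feature) => `${feature}=(self "${frameOrigin}")`)
    .join(', ');
}

const policy = buildPermissionsPolicy(
  ['camera', 'microphone'],
  'https://your-zoom-app.com'
);
console.log(policy);
// camera=(self "https://your-zoom-app.com"), microphone=(self "https://your-zoom-app.com")
```

Send the result from the parent page's server as the `Permissions-Policy` response header.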

## Common Tasks

### Basic iframe Embedding

```html
<!-- Parent page -->
<iframe
  id="zoom-frame"
  src="https://your-app.com/meeting-page"
  allow="camera; microphone; display-capture; autoplay; clipboard-write"
  sandbox="allow-scripts allow-same-origin allow-forms allow-popups"
  style="width: 100%; height: 600px; border: none;"
></iframe>
```
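
The same iframe can be created on demand, for example when the user clicks a join button. A minimal sketch using the attributes above; `createZoomFrame` is a hypothetical helper that takes the document as a parameter:

```javascript
// Hypothetical helper: build the meeting iframe from script
function createZoomFrame(doc, src) {
  const frame = doc.createElement('iframe');
  frame.setAttribute('id', 'zoom-frame');
  // allow and sandbox are read when the frame navigates, so set them before insertion
  frame.setAttribute('allow', 'camera; microphone; display-capture; autoplay; clipboard-write');
  frame.setAttribute('sandbox', 'allow-scripts allow-same-origin allow-forms allow-popups');
  frame.setAttribute('style', 'width: 100%; height: 600px; border: none;');
  frame.setAttribute('src', src);
  return frame;
}

// Browser usage:
// document.body.append(createZoomFrame(document, 'https://your-app.com/meeting-page'));
```

Changing `allow` or `sandbox` after the frame has loaded only takes effect on its next navigation.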

### Cross-Origin Setup with SharedArrayBuffer

SharedArrayBuffer is required for:
- 720p sending
- Virtual backgrounds
- Gallery view
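
To decide whether to offer these features, the page that loads the SDK can check its own context at runtime. A minimal sketch using the standard `crossOriginIsolated` global; `getSharedMemoryStatus` is a hypothetical helper, not a Zoom SDK API:

```javascript
// Hypothetical helper: report isolation and SharedArrayBuffer availability
function getSharedMemoryStatus(scope = globalThis) {
  return {
    isolated: scope.crossOriginIsolated === true,
    available: typeof scope.SharedArrayBuffer === 'function'
  };
}

if (!getSharedMemoryStatus().available) {
  console.warn('SharedArrayBuffer unavailable: check COOP/COEP headers');
}
```

Run the check inside the iframe, because an isolated parent does not guarantee an isolated frame.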

**Server headers (Node.js/Express)**:
```javascript
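const express = require('express');
const app = express();

// Register before routes and static handlers so every response gets both headers
app.use((req, res, next) => {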
  res.setHeader('Cross-Origin-Opener-Policy', 'same-origin');
  res.setHeader('Cross-Origin-Embedder-Policy', 'require-corp');
  next();
});
```

**Nginx config**:
```nginx
location / {
  add_header Cross-Origin-Opener-Policy same-origin;
  add_header Cross-Origin-Embedder-Policy require-corp;
}
```

**Cloudflare Workers**:
```javascript
addEventListener('fetch', event => {
  event.respondWith(handleRequest(event.request));
});

async function handleRequest(request) {
  const response = await fetch(request);
  // Headers on a fetched response are immutable, so copy it before modifying
  const newResponse = new Response(response.body, response);
  newResponse.headers.set('Cross-Origin-Opener-Policy', 'same-origin');
  newResponse.headers.set('Cross-Origin-Embedder-Policy', 'require-corp');
  return newResponse;
}
```
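
These snippets cover the top-level page. When the meeting page lives on another origin, its server has to opt in to being embedded by an isolated parent. A minimal Express-style sketch; `framedPageHeaders`, the `/meeting-page` mount path, and `https://parent-app.example` are assumptions for illustration:

```javascript
// Hypothetical middleware factory for the page loaded inside the iframe
function framedPageHeaders(parentOrigin) {
  return (req, res, next) => {
    // Required on the framed page when the parent uses require-corp
    res.setHeader('Cross-Origin-Embedder-Policy', 'require-corp');
    // Lets a cross-origin parent load this page
    res.setHeader('Cross-Origin-Resource-Policy', 'cross-origin');
    // Limits which sites may frame it (replaces any CSP header set earlier)
    res.setHeader('Content-Security-Policy', `frame-ancestors ${parentOrigin}`);
    next();
  };
}

// Express usage (placeholder origin):
// app.use('/meeting-page', framedPageHeaders('https://parent-app.example'));
```

The parent's iframe tag also needs `cross-origin-isolated` in its `allow` attribute. If the app already sends a CSP, merge `frame-ancestors` into it instead of overwriting it.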

### Permission Handling

```javascript
// Request permissions before joining
async function requestMediaPermissions() {
  try {
    await navigator.mediaDevices.getUserMedia({ 
      video: true, 
      audio: true 
    });
    return true;
  } catch (err) {
    console.error('Permission denied:', err);
    return false;
  }
}

// Check permission state
async function checkPermissions() {
  const camera = await navigator.permissions.query({ name: 'camera' });
  const microphone = await navigator.permissions.query({ name: 'microphone' });
  
  return {
    camera: camera.state,      // 'granted', 'denied', 'prompt'
    microphone: microphone.state
  };
}
```
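
A boolean result hides why access failed. The `name` of the `getUserMedia` error separates a denied permission from a missing or busy device. A minimal sketch; `describeMediaError` and the message wording are assumptions:

```javascript
// Hypothetical helper: turn a getUserMedia error into a user-facing hint
function describeMediaError(err) {
  switch (err.name) {
    case 'NotAllowedError':
      // Raised for a user denial and for a missing iframe allow entry
      return 'Access blocked: check browser permissions and the iframe allow attribute';
    case 'NotFoundError':
      return 'No camera or microphone found';
    case 'NotReadableError':
      return 'Device could not be started; another app may be using it';
    default:
      return `Media error: ${err.name}`;
  }
}

console.log(describeMediaError({ name: 'NotFoundError' }));
// No camera or microphone found
```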

### Communication Between Parent and iframe

**From parent to iframe**:
```javascript
// Parent page
const iframe = document.getElementById('zoom-frame');
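// Messages sent before the meeting page loads are lost; attach this before the frame finishes loading
iframe.addEventListener('load', () => {
  iframe.contentWindow.postMessage({
    type: 'JOIN_MEETING',
    meetingNumber: '123456789',
    password: 'pass'
  }, 'https://your-app.com'); // must match the iframe's origin
}, { once: true });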
```
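
If the meeting page registers its listener after asynchronous setup, a message from the parent can arrive too early. One option is a handshake in which the iframe announces that it is ready. A minimal sketch; `sendWhenReady` and the `FRAME_READY` message type are hypothetical:

```javascript
// Hypothetical helper: send `message` once the iframe reports FRAME_READY
function sendWhenReady(win, iframe, frameOrigin, message) {
  function onMessage(event) {
    // Accept the signal only from this iframe and its expected origin
    if (event.origin !== frameOrigin || event.source !== iframe.contentWindow) return;
    if (event.data?.type !== 'FRAME_READY') return;
    win.removeEventListener('message', onMessage); // send only once
    iframe.contentWindow.postMessage(message, frameOrigin);
  }
  win.addEventListener('message', onMessage);
}

// Browser usage (parent page):
// sendWhenReady(window, iframe, 'https://your-app.com', { type: 'JOIN_MEETING', meetingNumber: '123456789', password: 'pass' });
```

Call it before the iframe starts loading so the ready signal is not missed, and have the meeting page post `{ type: 'FRAME_READY' }` after adding its own `message` listener.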

**From iframe to parent**:
```javascript
// Inside iframe (meeting page)
window.parent.postMessage({
  type: 'MEETING_STATUS',
  status: 'joined'
}, '*');
```
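
When several trusted sites embed the meeting page, the target origin is not known in advance. A minimal sketch that reads it from `document.referrer` and checks it against an allowlist; `resolveParentOrigin` and the `.example` origins are hypothetical:

```javascript
// Hypothetical helper: return the parent's origin only if it is on the allowlist
function resolveParentOrigin(referrer, allowedOrigins) {
  if (!referrer) return null; // empty under a no-referrer policy
  const origin = new URL(referrer).origin;
  return allowedOrigins.includes(origin) ? origin : null;
}

const allowed = ['https://parent-app.example']; // placeholder allowlist
console.log(resolveParentOrigin('https://parent-app.example/lobby', allowed));
// https://parent-app.example
```

Resolve it on first load with `resolveParentOrigin(document.referrer, allowed)`, since the referrer changes if the iframe navigates, and skip posting when the result is `null`.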

**Receive messages**:
```javascript
// In parent or iframe
window.addEventListener('message', (event) => {
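  // Accept messages only from the other window's exact origin
  if (event.origin !== 'https://trusted-domain.com') return;
  // Ignore non-object payloads (destructuring null would throw)
  if (typeof event.data !== 'object' || event.data === null) return;

  const { type, ...data } = event.data;

  // handleMeetingStatus and handleLeaveMeeting are defined by your app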
  switch (type) {
    case 'MEETING_STATUS':
      handleMeetingStatus(data);
      break;
    case 'LEAVE_MEETING':
      handleLeaveMeeting();
      break;
  }
});
```
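
An origin check does not guarantee a well-formed payload, so the iframe can validate `JOIN_MEETING` fields before handing them to the SDK. A minimal sketch; `parseJoinMessage` is hypothetical and the digits-only rule for `meetingNumber` is an assumption based on the sample value:

```javascript
// Hypothetical helper: return join parameters, or null if the payload is invalid
function parseJoinMessage(data) {
  if (data?.type !== 'JOIN_MEETING') return null;
  const { meetingNumber, password = '' } = data;
  // Assumption: meeting numbers are sent as digit-only strings
  if (typeof meetingNumber !== 'string' || !/^\d+$/.test(meetingNumber)) return null;
  if (typeof password !== 'string') return null;
  return { meetingNumber, password }; // unexpected fields are dropped
}

console.log(parseJoinMessage({ type: 'JOIN_MEETING', meetingNumber: 'abc' }));
// null
```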

### Mobile Responsive Embedding

```html
<style>
  .zoom-container {
    position: relative;
    width: 100%;
    max-width: 1280px;
    margin: 0 auto;
  }
  
  .zoom-container iframe {
    width: 100%;
    height: 100vh;
    max-height: 720px;
    border: none;
  }
  
  @media (max-width: 768px) {
    .zoom-container iframe {
      height: calc(100vh - 60px); /* Account for mobile browser chrome */
    }
  }
</style>

<div class="zoom-container">
  <iframe src="..." allow="..."></iframe>
</div>
```
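
The fixed 60px offset is an estimate, and mobile toolbars change height as the user scrolls. An alternative is to size the iframe from the Visual Viewport API. A minimal sketch that reuses the 720px cap; `fitFrameToViewport` is a hypothetical helper:

```javascript
// Hypothetical helper: keep the iframe height in step with the visible area
function fitFrameToViewport(iframe, win, maxHeight = 720) {
  const viewport = win.visualViewport; // undefined in browsers without the API
  const resize = () => {
    const visible = viewport ? viewport.height : win.innerHeight;
    iframe.style.height = `${Math.min(Math.round(visible), maxHeight)}px`;
  };
  (viewport ?? win).addEventListener('resize', resize);
  resize(); // apply once immediately
}

// Browser usage:
// fitFrameToViewport(document.querySelector('.zoom-container iframe'), window);
```

The visual viewport can also shrink when the on-screen keyboard opens or the user pinch-zooms, so the frame may resize in those cases too.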

## Troubleshooting

| Issue | Solution |
|-------|----------|
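| Camera/mic blocked | Include `camera` and `microphone` in the iframe's `allow` attribute and serve the page over HTTPS |
| SharedArrayBuffer error | Send COOP/COEP on the top-level page and COEP on the framed page; confirm `crossOriginIsolated` is `true` inside the iframe |
| Cross-origin errors | With `require-corp`, load third-party resources through CORS or serve them with a `Cross-Origin-Resource-Policy` header |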
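
The camera, microphone, and SharedArrayBuffer issues can be narrowed down from the iframe's console. A minimal sketch; `diagnoseEmbedding` is a hypothetical helper, and `document.featurePolicy` is non-standard, so that check is skipped where it is absent:

```javascript
// Hypothetical helper: collect likely causes of embedding failures
function diagnoseEmbedding(win) {
  const hints = [];
  if (!win.isSecureContext) hints.push('Serve the page over HTTPS');
  if (!win.crossOriginIsolated) hints.push('Add COOP/COEP headers');
  const featurePolicy = win.document.featurePolicy; // non-standard, may be undefined
  for (const feature of ['camera', 'microphone']) {
    if (featurePolicy && !featurePolicy.allowsFeature(feature)) {
      hints.push(`Add ${feature} to the iframe allow attribute`);
    }
  }
  return hints;
}

// Browser usage (inside the iframe):
// console.log(diagnoseEmbedding(window));
```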

## Resources

- **Meeting SDK Web**: https://developers.zoom.us/docs/meeting-sdk/web/
- **Video SDK Web**: https://developers.zoom.us/docs/video-sdk/web/
