# Zoom Phone Smart Embed CRM Integration

Build CRM communication workflows by combining Zoom Phone Smart Embed, OAuth-authenticated Phone APIs, and webhook and event ingestion.

## Skills Needed

- `phone` (primary)
- `zoom-oauth`
- `zoom-rest-api`
- `zoom-webhooks`

## Core Architecture

1. Authenticate users and admins with OAuth.
2. Embed Zoom Phone in a CRM side panel.
3. Capture Smart Embed events and correlate them with CRM records.
4. Fetch call history and call element details from the Phone APIs.
5. Store call outcomes, notes, and follow-up tasks.

## High-Value Use Cases

- Click-to-call from an account or contact table.
- Post-call sync of call dispositions and notes.
- SMS follow-up with status tracking.
- Real-time supervisor dashboards using webhook updates.
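
For the supervisor dashboard case, one option is to keep only the newest status per call. This is a minimal sketch, assuming webhook deliveries may be duplicated or arrive out of order and that each one has already been verified and mapped to a simpler record. The status values, field names, and `SupervisorBoard` class are hypothetical, not the Zoom webhook schema.

```typescript
// Hypothetical normalized status values and fields.
type CallStatus = "ringing" | "connected" | "ended";

interface StatusUpdate {
  callId: string;
  status: CallStatus;
  eventTs: number; // assumed event timestamp in milliseconds
}

// Hypothetical in-memory store backing a dashboard.
class SupervisorBoard {
  private readonly latest = new Map<string, StatusUpdate>();

  // Returns true if the update was stored, false if it was a duplicate or stale.
  apply(update: StatusUpdate): boolean {
    const current = this.latest.get(update.callId);
    if (current !== undefined && update.eventTs <= current.eventTs) {
      return false;
    }
    this.latest.set(update.callId, update);
    return true;
  }

  // Calls whose newest known status is not "ended".
  activeCalls(): StatusUpdate[] {
    return Array.from(this.latest.values()).filter((u) => u.status !== "ended");
  }
}
```

Ended calls stay in the map so that a late `connected` update cannot make a finished call look active again; a long-running service would also need to evict old entries. The same newest-timestamp-wins rule could track SMS status, keyed by message ID instead of call ID.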

## Where to Go Next

- `../../phone/SKILL.md`
- `../../phone/RUNBOOK.md`
- `../../phone/references/deprecations-and-migrations.md`
