# Meeting SDK 5-Minute Preflight Runbook

Run these checks before deep debugging. They catch the most common Meeting SDK failures quickly.

## Skill Doc Standard Note

- The standard agent-skill entrypoint is `SKILL.md`.
- This runbook is a recommended operational convention, not a required skill file.
- `SKILL.md` also serves as the navigation entry for larger skill docs.

## 1) Confirm Integration Mode

- Identify which mode the app uses: Web Client View (CDN/global `ZoomMtg`) or Web Component View (npm `ZoomMtgEmbedded`).
- Do not mix APIs from the two modes in the same integration.
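
One quick way to spot mode mixing is to search the app's sources for both entry points. This is a minimal sketch, assuming the identifiers appear literally in source; `detect_mode` and its output labels are hypothetical.

```bash
# Hypothetical helper: report which Meeting SDK web API the sources in DIR reference.
detect_mode() {
  client=no
  component=no
  # -w matches whole words, so ZoomMtg does not also match ZoomMtgEmbedded.
  if grep -rqw 'ZoomMtg' "$1"; then client=yes; fi
  if grep -rqw 'ZoomMtgEmbedded' "$1"; then component=yes; fi
  case "$client/$component" in
    yes/yes) echo mixed ;;
    yes/no)  echo client-view ;;
    no/yes)  echo component-view ;;
    *)       echo none ;;
  esac
}
```

Point it at your own source directory (for example `detect_mode ./src`), not `node_modules`. A `mixed` result can be legitimate if separate pages use separate modes, so treat it as a prompt to look closer.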

## 2) Confirm Signature Path

- Generate the signature server-side with the SDK Secret.
- Never expose the SDK Secret in browser code.
- Confirm the `meetingNumber` and `role` in the signature payload match the join request.
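
The match check can be done by decoding the signature locally. This sketch assumes the signature is a JWT with a flat, single-line JSON payload whose claims are named `mn` (meeting number) and `role`; confirm those names against your signer. The function names are hypothetical.

```bash
# Hypothetical helper: print one claim from a JWT payload (decodes only, does not verify).
jwt_claim() {
  # The payload is the second dot-separated segment, base64url-encoded.
  seg=$(printf '%s' "$1" | cut -d. -f2 | tr '_-' '/+')
  # Restore the padding that base64url omits.
  while [ $(( ${#seg} % 4 )) -ne 0 ]; do seg="$seg="; done
  printf '%s' "$seg" | base64 -d |
    sed -n "s/.*\"$2\" *: *\"\{0,1\}\([^\",}]*\).*/\1/p"
}

# Hypothetical helper: check_signature TOKEN MEETING_NUMBER ROLE
# Assumption: the claims are named "mn" and "role".
check_signature() {
  if [ "$(jwt_claim "$1" mn)" = "$2" ] && [ "$(jwt_claim "$1" role)" = "$3" ]; then
    echo match
  else
    echo mismatch
  fi
}
```

Decoding needs no SDK Secret, so this only compares payload values; it does not prove the token was signed with the right key.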

## 3) Confirm Join Payload Hygiene

- Pass only valid values; avoid undefined optional fields.
- Ensure meeting number is normalized as digits string.
- If rendering issues appear, test with safer default view settings.
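
The first two checks can be sketched as below, assuming you have logged the join payload as JSON. Both function names are hypothetical, and the lint only catches `null` values and the literal string `"undefined"`.

```bash
# Hypothetical helper: strip spaces, dashes, and any other non-digit characters.
normalize_meeting_number() {
  digits=$(printf '%s' "$1" | tr -cd '0-9')
  if [ -z "$digits" ]; then
    echo "no digits in meeting number" >&2
    return 1
  fi
  printf '%s\n' "$digits"
}

# Hypothetical helper: read JSON on stdin and print fields set to null or "undefined".
lint_join_payload() {
  # grep exits 1 when nothing matches; a clean payload is not an error here.
  grep -oE '"[A-Za-z_]+" *: *(null|"undefined")' || true
}

normalize_meeting_number '123 4567-8901'   # prints 12345678901
```

Use the same normalized value for both the signature request and the join call so the two cannot drift apart.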

## 4) Confirm Browser + Security Prereqs

- If you use advanced media features that require cross-origin isolation, validate the COOP/COEP setup.
- Avoid global CSS resets that break Zoom UI layouts.
- Ensure page overlays and `z-index` rules do not hide the meeting container.
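
The COOP/COEP check can start from the page's response headers. This is a minimal sketch; `check_isolation` and its output labels are hypothetical, and it assumes the headers are piped in on stdin.

```bash
# Hypothetical helper: read HTTP response headers on stdin and check COOP/COEP values.
check_isolation() {
  # Header names are case-insensitive; lowercase everything and drop CR line endings.
  headers=$(tr -d '\r' | tr 'A-Z' 'a-z')
  # Keep only the policy token, ignoring parameters such as report-to.
  coop=$(printf '%s\n' "$headers" |
    sed -n 's/^cross-origin-opener-policy: *\([a-z-]*\).*/\1/p' | tail -n 1)
  coep=$(printf '%s\n' "$headers" |
    sed -n 's/^cross-origin-embedder-policy: *\([a-z-]*\).*/\1/p' | tail -n 1)
  case "$coop/$coep" in
    same-origin/require-corp|same-origin/credentialless) echo headers-ok ;;
    *) echo "headers-missing coop=$coop coep=$coep" ;;
  esac
}
```

Usage: `curl -sS -D - -o /dev/null "$MEETING_SDK_BASE_URL" | check_isolation`. Correct headers are necessary but not sufficient, so also confirm `crossOriginIsolated` is `true` in the browser console.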

## 5) Confirm Routing and Base Path

- The signature endpoint must be reachable from the frontend (a same-origin proxy is recommended).
- In subpath deployments, verify that fetch URLs include the base path and that reverse proxy rewrites route them to the backend.
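
To see which URL the proxy actually serves, probe the endpoint both with and without the subpath. This sketch assumes the endpoint lives at `/api/signature`; `probe_paths` is a hypothetical name.

```bash
# Hypothetical helper: probe_paths ORIGIN SUBPATH
# Prints status code and content type for the root and subpath variants of the endpoint.
probe_paths() {
  origin=${1%/}            # drop a trailing slash
  sub=${2#/}               # drop a leading slash
  sub=${sub%/}             # drop a trailing slash
  # Assumption: the signature endpoint path is /api/signature.
  for url in "$origin/api/signature" "$origin/$sub/api/signature"; do
    result=$(curl -sS -o /dev/null -w '%{http_code} %{content_type}' "$url")
    printf '%s %s\n' "$url" "$result"
  done
}
```

For example, `probe_paths https://example.com /myapp` (both values are placeholders). If only the subpath variant returns JSON, a root-absolute fetch such as `/api/signature` in the frontend will miss it.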

## 6) Quick Probes

- The signature endpoint returns JSON with a non-empty signature.
- A failed join call returns an actionable SDK error (not a generic 404 HTML page).
- The browser console shows no mixed-content or CORS blocks.

### Copy/Paste Validation Commands

```bash
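# Report an error if the app's base URL is not set
: "${MEETING_SDK_BASE_URL:?set MEETING_SDK_BASE_URL first}"

# 1) Verify the signature endpoint responds with JSON
#    (this sends a GET; adjust the method and body if your endpoint expects POST)
curl -sS -i "$MEETING_SDK_BASE_URL/api/signature"

# 2) Verify the app page is reachable and returns HTML
curl -sS -i "$MEETING_SDK_BASE_URL"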
```

Expected: the signature endpoint returns JSON and the app page returns HTML (not generic 404/502 pages).
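
To script the signature probe instead of reading the output by eye, a small classifier can help. This sketch assumes the response field is named `signature`; `check_signature_response` and its labels are hypothetical, and it pattern-matches rather than fully parsing JSON.

```bash
# Hypothetical helper: read a response body on stdin and classify it.
check_signature_response() {
  body=$(cat)
  # An HTML body usually means a proxy error page or an SPA fallback route.
  if printf '%s' "$body" | grep -qiE '<html|<!doctype'; then
    echo html-page
    return 1
  fi
  # Assumption: the JSON field is named "signature".
  if printf '%s' "$body" | grep -qE '"signature" *: *"[^"]+"'; then
    echo ok
  else
    echo missing-signature
    return 1
  fi
}
```

Usage: `curl -sS "$MEETING_SDK_BASE_URL/api/signature" | check_signature_response`.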

## 7) Fast Decision Tree

- **Black/blank UI** -> check CSS/z-index, mode mismatch, and payload field hygiene.
- **Join fails quickly** -> check for a signature payload mismatch or an expired signature.
- **Intermittent load issues** -> check cross-origin isolation and browser extension interference.
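
For the "join fails quickly" branch, expiry is cheap to rule out. This is a minimal sketch, assuming the signature is a JWT with a numeric `exp` claim in Unix seconds; `signature_ttl` is a hypothetical name.

```bash
# Hypothetical helper: signature_ttl TOKEN [NOW]
# Prints seconds until expiry; a negative value means the token has expired.
signature_ttl() {
  # Convert the base64url payload segment to padded base64.
  seg=$(printf '%s' "$1" | cut -d. -f2 | tr '_-' '/+')
  while [ $(( ${#seg} % 4 )) -ne 0 ]; do seg="$seg="; done
  # Assumption: the expiry claim is "exp", in Unix seconds.
  exp=$(printf '%s' "$seg" | base64 -d | sed -n 's/.*"exp" *: *\([0-9]*\).*/\1/p')
  if [ -z "$exp" ]; then
    echo "no exp claim found" >&2
    return 1
  fi
  now=${2:-$(date +%s)}   # NOW can be passed explicitly for testing
  echo $(( exp - now ))
}
```

An unexpectedly huge value often means `exp` was written in milliseconds instead of seconds.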

## 8) SDK Selection Guardrail

- Use the Meeting SDK to embed the Zoom meeting experience in your app.
- Use the Video SDK to build a fully custom video UX.

## 9) Wrong-Path Detector (SDK vs REST)

- If the implementation produces `join_url` links instead of SDK join calls, you are on the REST path.
- If the code depends on `GET/POST /v2/meetings` but the user asked for an embedded in-app join UX, you are on the wrong path.
- For a Meeting SDK MVP, require both a signature endpoint and a frontend `ZoomMtg`/`ZoomMtgEmbedded` join call.
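
These signals can be turned into a rough source scan. This is a heuristic sketch, assuming the markers appear literally in source; `detect_path` and its labels are hypothetical.

```bash
# Hypothetical helper: classify the sources in DIR as SDK, REST, both, or unknown.
detect_path() {
  rest=no
  sdk=no
  # REST markers: join links or meeting endpoints.
  if grep -rqE 'join_url|/v2/meetings' "$1"; then rest=yes; fi
  # SDK markers: either web entry point, matched as a whole word.
  if grep -rqwE 'ZoomMtg|ZoomMtgEmbedded' "$1"; then sdk=yes; fi
  case "$sdk/$rest" in
    yes/no)  echo sdk ;;
    no/yes)  echo rest-only ;;
    yes/yes) echo both ;;
    *)       echo unknown ;;
  esac
}
```

`rest-only` is the wrong-path signal for an embedded join UX. `both` may be fine, for example when REST manages meetings and the SDK handles the join.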
