---
name: build-zoom-meeting-sdk-app
description: Reference skill for Zoom Meeting SDK. Use after routing to a meeting-embed workflow when implementing real Zoom meeting joins, platform-specific SDK behavior, auth and join flows, waiting room issues, or meeting bot patterns.
triggers:
  - "embed meeting"
  - "embed zoom meeting"
  - "integrate meeting"
  - "meeting in web app"
  - "meeting in website"
  - "add zoom to website"
  - "meeting sdk"
  - "join meeting programmatically"
  - "meeting bot"
  - "bot joins meeting"
  - "joining meeting timeout"
  - "join meeting failed"
  - "waiting room"
  - "hide meeting info"
  - "hide meeting password"
---

# /build-zoom-meeting-sdk-app

Background reference for embedded Zoom meetings across web, mobile, desktop, and Linux bot environments. Prefer `build-zoom-meeting-app` or `build-zoom-bot` first, then route here for platform detail.

# Zoom Meeting SDK

Embed the full Zoom meeting experience into web, mobile, desktop, and headless integrations.

## Hard Routing Guardrail (Read First)

- If the user asks to embed or join meetings inside their app UI, route to a Meeting SDK implementation.
- Do not switch to a REST-only meeting link flow unless the user explicitly asks for meeting resource management or browser `join_url` links.
- The Meeting SDK join path requires an SDK signature plus an SDK join call; a REST `join_url` is not a Meeting SDK join payload.
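
A minimal sketch of the last rule: the SDK join options are built from the meeting number, passcode, and signature, and `join_url` is never read. The helper `buildSdkJoinOptions` is hypothetical, and the `id` and `password` fields on the meeting object are assumptions about the REST response shape.

```javascript
// Hypothetical helper: build Client View join options from a REST meeting object.
// Assumption: the meeting object carries `id` and `password` next to `join_url`.
function buildSdkJoinOptions(meeting, { sdkKey, signature, userName }) {
  if (!signature) {
    // A browser link cannot stand in for the server-generated signature.
    throw new Error('SDK signature required; join_url cannot replace it');
  }
  return {
    sdkKey,
    signature,
    meetingNumber: String(meeting.id).replace(/\D/g, ''), // digits only
    userName,
    passWord: meeting.password || '', // Client View spelling: capital W
  };
}
```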

## Prerequisites

- A Zoom app with Meeting SDK credentials
- The app's SDK Key and SDK Secret from the Marketplace
- A platform-specific development environment (Web, Android, iOS, macOS, React Native, Unreal, Electron, Linux, or Windows)

> **Need help with OAuth or signatures?** See the **[zoom-oauth](../oauth/SKILL.md)** skill for authentication flows.

> **Need pre-join diagnostics on web?** Use **[probe-sdk](../probe-sdk/SKILL.md)** before Meeting SDK init/join to gate low-readiness devices/networks.

> **Start troubleshooting fast:** Use the **[5-Minute Runbook](RUNBOOK.md)** before deep debugging.

## Quick Start (Web - Client View via CDN)

```html
<script src="https://source.zoom.us/3.1.6/lib/vendor/react.min.js"></script>
<script src="https://source.zoom.us/3.1.6/lib/vendor/react-dom.min.js"></script>
<script src="https://source.zoom.us/3.1.6/lib/vendor/redux.min.js"></script>
<script src="https://source.zoom.us/3.1.6/lib/vendor/redux-thunk.min.js"></script>
<script src="https://source.zoom.us/3.1.6/lib/vendor/lodash.min.js"></script>
<script src="https://source.zoom.us/3.1.6/zoom-meeting-3.1.6.min.js"></script>

<script>
// CDN provides ZoomMtg (Client View - full page)
// For ZoomMtgEmbedded (Component View), use npm instead

ZoomMtg.preLoadWasm();
ZoomMtg.prepareWebSDK();

ZoomMtg.init({
  leaveUrl: window.location.href,
  patchJsMedia: true,
  disableCORP: !window.crossOriginIsolated,
  success: function() {
    ZoomMtg.join({
      sdkKey: 'YOUR_SDK_KEY',
      signature: 'YOUR_SIGNATURE',  // Generate server-side!
      meetingNumber: 'MEETING_NUMBER',
      userName: 'User Name',
      passWord: '',  // Note: camelCase with capital W
      success: function(res) { console.log('Joined'); },
      error: function(err) { console.error(err); }
    });
  },
  error: function(err) { console.error(err); }
});
</script>
```
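
The nested `success`/`error` callbacks above can be flattened into `async`/`await`. This is a sketch, not part of the SDK: `callAsPromise` and `joinClientView` are hypothetical helpers, and it assumes each call fires exactly one of its two callbacks.

```javascript
// Hypothetical helper: adapt a { success, error } callback API to a Promise.
// Assumption: the wrapped call invokes exactly one of the two callbacks.
function callAsPromise(method, options) {
  return new Promise((resolve, reject) => {
    method({ ...options, success: resolve, error: reject });
  });
}

// Hypothetical helper: same sequence as the quick start, with one error path.
async function joinClientView(zoomMtg, initOptions, joinOptions) {
  zoomMtg.preLoadWasm();
  zoomMtg.prepareWebSDK();
  // Arrow wrappers keep `zoomMtg` as the receiver of each method call.
  await callAsPromise((opts) => zoomMtg.init(opts), initOptions);
  return callAsPromise((opts) => zoomMtg.join(opts), joinOptions);
}
```

Pass the global `ZoomMtg` as the first argument; a single `try`/`catch` around the call then covers both init and join failures.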

## Critical Notes (Web)

### 1. CDN vs npm - Different APIs!

| Distribution | Global Object | View Type | API Style |
|--------------|---------------|-----------|-----------|
| CDN (`zoom-meeting-{ver}.min.js`) | `ZoomMtg` | Client View (full-page) | Callbacks |
| npm (`@zoom/meetingsdk`) | `ZoomMtgEmbedded` | Component View (embeddable) | Promises |
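
For contrast with the callback-based quick start, here is a minimal sketch of the promise-based Component View flow. The wrapper `joinComponentView` is hypothetical; the `createClient`/`init`/`join` sequence, the `zoomAppRoot` and `language` options, and the lowercase `password` key are assumptions to check against the SDK version you install.

```javascript
// Hypothetical wrapper. In an app, the first argument is assumed to come from:
//   import ZoomMtgEmbedded from '@zoom/meetingsdk/embedded';
async function joinComponentView(ZoomMtgEmbedded, rootElement, params) {
  const client = ZoomMtgEmbedded.createClient();

  // Assumption: zoomAppRoot is the DOM element that hosts the meeting UI.
  await client.init({ zoomAppRoot: rootElement, language: 'en-US' });

  await client.join({
    sdkKey: params.sdkKey,
    signature: params.signature, // generated server-side
    meetingNumber: params.meetingNumber,
    userName: params.userName,
    password: params.password || '', // assumed lowercase here, unlike passWord
  });
  return client;
}
```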

### 2. Backend Required for Production

**Never expose the SDK Secret in client code.** Generate signatures server-side:

```javascript
// server.js (Node.js example)
const KJUR = require('jsrsasign');

app.post('/api/signature', (req, res) => {
  const { meetingNumber, role } = req.body;
  const iat = Math.floor(Date.now() / 1000) - 30;
  const exp = iat + 60 * 60 * 2;
  
  const header = { alg: 'HS256', typ: 'JWT' };
  const payload = {
    sdkKey: process.env.ZOOM_SDK_KEY,
    mn: String(meetingNumber).replace(/\D/g, ''),
    role: parseInt(role, 10),
    iat, exp, tokenExp: exp
  };
  
  const signature = KJUR.jws.JWS.sign('HS256',
    JSON.stringify(header),
    JSON.stringify(payload),
    process.env.ZOOM_SDK_SECRET
  );
  
  res.json({ signature, sdkKey: process.env.ZOOM_SDK_KEY });
});
```
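
A minimal sketch of the browser side of this exchange, assuming the page and `/api/signature` share an origin. The name `fetchSignature` and the injectable `fetchImpl` parameter are hypothetical.

```javascript
// Hypothetical client helper: request a signature from the backend endpoint.
// Assumption: the endpoint is served from the same origin as the page.
async function fetchSignature(meetingNumber, role = 0, fetchImpl = fetch) {
  const res = await fetchImpl('/api/signature', {
    method: 'POST',
    headers: { 'Content-Type': 'application/json' },
    body: JSON.stringify({ meetingNumber, role }),
  });
  if (!res.ok) {
    throw new Error(`Signature request failed with HTTP ${res.status}`);
  }
  // Only the signature and the SDK Key reach the browser, never the Secret.
  const { signature, sdkKey } = await res.json();
  return { signature, sdkKey };
}
```

Pass the returned `signature` and `sdkKey` to the join call, with the same meeting number that was signed.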

### 3. CSS Conflicts - Avoid Global Resets

A global reset such as `* { margin: 0; }` also matches Zoom's elements and breaks its UI. Scope your styles to your own container:

```css
/* BAD */
* { margin: 0; padding: 0; }

/* GOOD */
.your-app, .your-app * { box-sizing: border-box; }
```

### 4. Client View Toolbar Cropping Fix

If the toolbar falls off screen, scale down the Zoom UI:

```css
#zmmtg-root {
  position: fixed !important;
  top: 0 !important;
  left: 0 !important;
  right: 0 !important;
  bottom: 0 !important;
  width: 100vw !important;
  height: 100vh !important;
  /* Critical for SPAs (React/Next/etc): ensure Zoom UI isn't behind your app shell/overlays. */
  z-index: 9999 !important;
  transform: scale(0.95) !important;
  transform-origin: top center !important;
}
```
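
If `0.95` does not fit your layout, the factor can be estimated. With a top transform origin, content that overflows a viewport of height `H` by `d` pixels fits when `scale * (H + d) <= H`. The sketch below assumes you have measured `d` yourself; `fitScale` is a hypothetical helper.

```javascript
// Hypothetical helper: largest two-decimal scale with scale * (H + d) <= H.
// Assumption: overflowPx is the measured amount cropped at the bottom.
function fitScale(viewportHeight, overflowPx) {
  if (overflowPx <= 0) return 1; // nothing is cropped
  // Round down so the result never exceeds the exact ratio.
  return Math.floor((100 * viewportHeight) / (viewportHeight + overflowPx)) / 100;
}

console.log(fitScale(900, 40)); // 0.95
```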

### 5. Hide Your App When the Meeting Starts

Client View takes over the full page, so hide your own UI:

```javascript
// In ZoomMtg.init success callback:
document.documentElement.classList.add('meeting-active');
document.body.classList.add('meeting-active');
```

```css
body.meeting-active .your-app { display: none !important; }
body.meeting-active { background: #000 !important; }
```
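
Because the class is added when init succeeds, a later join failure would leave your app hidden. A minimal sketch of a reversible version follows; `setMeetingActive` is a hypothetical helper, and `doc` is the page's `document`.

```javascript
// Hypothetical helper: add or remove the meeting-active class in one place.
function setMeetingActive(doc, active) {
  for (const el of [doc.documentElement, doc.body]) {
    // The second argument forces the class on (true) or off (false).
    el.classList.toggle('meeting-active', active);
  }
}
```

Call `setMeetingActive(document, true)` in the `init` success callback and `setMeetingActive(document, false)` in the `join` error callback.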

## UI Options (Web)

The Meeting SDK provides **Zoom's UI with customization options** in two views:

| View | Description |
|------|-------------|
| **Component View** | Extractable, customizable UI that embeds the meeting in a `div` on your page |
| **Client View** | Full-page Zoom UI experience |

**Note**: Unlike the Video SDK, where you build the UI from scratch, the Meeting SDK starts from Zoom's UI and lets you customize on top of it.

## Key Concepts

| Concept | Description |
|---------|-------------|
| SDK Key/Secret | Credentials from Marketplace |
| Signature | JWT signed with SDK Secret |
| Component View | Extractable, customizable UI (Web) |
| Client View | Full-page Zoom UI (Web) |
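
Since the signature is an HS256 JWT, it can be inspected when a join fails. This server-side debugging sketch uses Node's built-in `crypto` instead of `jsrsasign`; `inspectSignature` is hypothetical, and it assumes the `mn`, `role`, and `exp` claims from the backend example and a Secret used as a plain UTF-8 string.

```javascript
const crypto = require('crypto');

// Hypothetical debugging helper: decode the claims and recompute the HMAC.
// Assumption: the token was signed with the Secret as a UTF-8 string.
function inspectSignature(token, secret, nowSeconds = Math.floor(Date.now() / 1000)) {
  const parts = token.split('.');
  if (parts.length !== 3) throw new Error('Not a JWT: expected header.payload.signature');
  const [header, payload, mac] = parts;

  const claims = JSON.parse(Buffer.from(payload, 'base64url').toString('utf8'));
  // HS256 signs the string "<header>.<payload>" with HMAC-SHA256.
  const expected = crypto
    .createHmac('sha256', secret)
    .update(`${header}.${payload}`)
    .digest('base64url');

  return {
    meetingNumber: claims.mn,
    role: claims.role,
    expired: claims.exp <= nowSeconds,
    signedWithSecret: expected === mac, // plain comparison: for debugging only
  };
}
```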

## Detailed References

### Platform Guides
- **[android/SKILL.md](android/SKILL.md)** - Android SDK (default/custom UI, join/start/auth lifecycle, mobile integration)
- **[android/references/android-reference-map.md](android/references/android-reference-map.md)** - Android API surface map and drift watchpoints
- **[ios/SKILL.md](ios/SKILL.md)** - iOS SDK (default/custom UI, join/start/auth lifecycle, mobile integration)
- **[ios/references/ios-reference-map.md](ios/references/ios-reference-map.md)** - iOS API surface map and drift watchpoints
- **[macos/SKILL.md](macos/SKILL.md)** - macOS SDK (desktop default/custom UI, service controllers, host flows)
- **[macos/references/macos-reference-map.md](macos/references/macos-reference-map.md)** - macOS API surface map and drift watchpoints
- **[unreal/SKILL.md](unreal/SKILL.md)** - Unreal Engine wrapper (C++/Blueprint wrapper behavior and SDK mapping)
- **[unreal/references/unreal-reference-map.md](unreal/references/unreal-reference-map.md)** - Unreal wrapper reference map and version-lag notes
- **[references/android.md](references/android.md)** - Android pointer doc for fast routing from broad Meeting SDK queries
- **[references/ios.md](references/ios.md)** - iOS pointer doc for fast routing from broad Meeting SDK queries
- **[references/macos.md](references/macos.md)** - macOS pointer doc for fast routing from broad Meeting SDK queries
- **[references/unreal.md](references/unreal.md)** - Unreal pointer doc for fast routing from broad Meeting SDK queries
- **[linux/SKILL.md](linux/SKILL.md)** - Linux SDK headless bot skill entrypoint
- **[linux/linux.md](linux/linux.md)** - Linux SDK (C++ headless bots, raw media access)
- **[linux/references/linux-reference.md](linux/references/linux-reference.md)** - Linux dependencies, Docker, troubleshooting
- **[react-native/SKILL.md](react-native/SKILL.md)** - React Native SDK (iOS/Android wrapper, join/start flows, bridge setup)
- **[electron/SKILL.md](electron/SKILL.md)** - Electron SDK (desktop wrapper, auth/join flows, module controllers, raw data)
- **[windows/SKILL.md](windows/SKILL.md)** - Windows SDK (C++ desktop applications, raw media access)
- **[windows/references/windows-reference.md](windows/references/windows-reference.md)** - Windows dependencies, Visual Studio setup, troubleshooting
- **[web/references/web.md](web/references/web.md)** - Web SDK (Component + Client View)
- **[web/references/web-tracking-id.md](web/references/web-tracking-id.md)** - Tracking ID configuration

### Features
- **[references/authorization.md](references/authorization.md)** - SDK JWT generation
- **[references/bot-authentication.md](references/bot-authentication.md)** - ZAK vs OBF vs JWT tokens for bots
- **[references/breakout-rooms.md](references/breakout-rooms.md)** - Programmatic breakout room management
- **[references/ai-companion.md](references/ai-companion.md)** - AI Companion controls in meetings
- **[references/webinars.md](references/webinars.md)** - Webinar SDK features
- **[references/forum-top-questions.md](references/forum-top-questions.md)** - Common forum question patterns (what to cover)
- **[references/triage-intake.md](references/triage-intake.md)** - What to ask first (turn vague reports into answers)
- **[references/signature-playbook.md](references/signature-playbook.md)** - Signature/root-cause playbook
- **[references/multiple-meetings.md](references/multiple-meetings.md)** - Joining multiple meetings / multiple instances
- **[references/troubleshooting.md](references/troubleshooting.md)** - Common issues and solutions

## Sample Repositories

### Official (by Zoom)

| Type | Repository | Stars |
|------|------------|-------|
| Linux Headless | [meetingsdk-headless-linux-sample](https://github.com/zoom/meetingsdk-headless-linux-sample) | 4 |
| Linux Raw Data | [meetingsdk-linux-raw-recording-sample](https://github.com/zoom/meetingsdk-linux-raw-recording-sample) | 0 |
| Web | [meetingsdk-web-sample](https://github.com/zoom/meetingsdk-web-sample) | 643 |
| Web NPM | [meetingsdk-web](https://github.com/zoom/meetingsdk-web) | 324 |
| React | [meetingsdk-react-sample](https://github.com/zoom/meetingsdk-react-sample) | 177 |
| Auth | [meetingsdk-auth-endpoint-sample](https://github.com/zoom/meetingsdk-auth-endpoint-sample) | 124 |
| Angular | [meetingsdk-angular-sample](https://github.com/zoom/meetingsdk-angular-sample) | 60 |
| Vue.js | [meetingsdk-vuejs-sample](https://github.com/zoom/meetingsdk-vuejs-sample) | 42 |

**Full list**: See [general/references/community-repos.md](../general/references/community-repos.md)

## Resources

- **Official docs**: https://developers.zoom.us/docs/meeting-sdk/
- **Developer forum**: https://devforum.zoom.us/

## Environment Variables

- See [references/environment-variables.md](references/environment-variables.md) for standardized `.env` keys and where to find each value.
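
A missing key or secret is easier to diagnose at startup than at join time. This is a minimal sketch of a fail-fast check; `requireEnv` is a hypothetical helper, and the variable names in the usage note come from the backend example above.

```javascript
// Hypothetical helper: return the named variables, or throw if any is unset or empty.
function requireEnv(names, env = process.env) {
  const missing = names.filter((name) => !env[name]);
  if (missing.length > 0) {
    // Report names only; never log the values.
    throw new Error(`Missing environment variables: ${missing.join(', ')}`);
  }
  return Object.fromEntries(names.map((name) => [name, env[name]]));
}
```

Call `requireEnv(['ZOOM_SDK_KEY', 'ZOOM_SDK_SECRET'])` once before the server starts listening.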
