# Meeting SDK Android 5-Minute Preflight Runbook

Run these checks before starting deep debugging.

## Skill Doc Standard Note

- Skill entrypoint is `SKILL.md`.
- This runbook is an operational convention (recommended), not a required skill file.
- SDK/API names can change between versions; validate current names against the official docs or `raw-docs/` before release.

## 1) Confirm Integration Surface

- Confirm this is a Meeting SDK embed path for Android (not REST `join_url` only).
- Choose default/full UI first, then move to custom UI after stable join/start.
- Wrapper platforms (Web/React Native/Electron) require extra runtime and bridge checks.

## 2) Confirm Required Credentials

- Meeting SDK app credentials (Client ID/Secret).
- Backend-generated Meeting SDK signature/JWT.
- Meeting identifiers (`meetingNumber`, password) and ZAK for host start flows when needed.
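
A minimal sketch of the backend signing step, assuming an HS256 JWT signed with the Client Secret. `SdkJwtSigner` is a hypothetical helper, and the claim names (`appKey`, `iat`, `exp`, `tokenExp`) are assumptions to verify against the current docs, along with the allowed token lifetime.

```java
import java.nio.charset.StandardCharsets;
import java.security.GeneralSecurityException;
import java.util.Base64;
import java.util.Locale;
import javax.crypto.Mac;
import javax.crypto.spec.SecretKeySpec;

/** Hypothetical backend helper; not part of the Meeting SDK. */
final class SdkJwtSigner {
    // JWT segments use URL-safe Base64 without padding.
    private static final Base64.Encoder B64 = Base64.getUrlEncoder().withoutPadding();

    static String sign(String clientId, String clientSecret, long nowSec, long ttlSec) {
        String header = "{\"alg\":\"HS256\",\"typ\":\"JWT\"}";
        long exp = nowSec + ttlSec;
        // Assumption: these claim names match what the SDK expects.
        // Assumption: clientId contains no characters that need JSON escaping.
        String payload = String.format(Locale.ROOT,
                "{\"appKey\":\"%s\",\"iat\":%d,\"exp\":%d,\"tokenExp\":%d}",
                clientId, nowSec, exp, exp);
        String signingInput = encode(header) + "." + encode(payload);
        try {
            Mac mac = Mac.getInstance("HmacSHA256");
            mac.init(new SecretKeySpec(
                    clientSecret.getBytes(StandardCharsets.UTF_8), "HmacSHA256"));
            byte[] signature = mac.doFinal(signingInput.getBytes(StandardCharsets.UTF_8));
            return signingInput + "." + B64.encodeToString(signature);
        } catch (GeneralSecurityException e) {
            throw new IllegalStateException("HMAC-SHA256 signing failed", e);
        }
    }

    private static String encode(String json) {
        return B64.encodeToString(json.getBytes(StandardCharsets.UTF_8));
    }
}
```

Only the resulting token should reach the device; the Client Secret stays on the backend. Timestamps are in seconds, not milliseconds.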

## 3) Confirm Lifecycle Order

1. Initialize the SDK and register event handlers.
2. Authenticate the SDK session with the backend-generated signature/JWT.
3. Join or start the meeting/webinar with role-appropriate credentials.
4. Handle in-meeting events and network/media state updates.
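
The ordering above can be enforced with a small guard that fails fast on out-of-order steps. This is a sketch: `LifecycleGate` and its stage names are hypothetical and do not correspond to SDK types.

```java
/** Hypothetical guard for the init -> auth -> join/start order; not an SDK type. */
final class LifecycleGate {
    // Assumed stage names, declared in the required order.
    enum Stage { NEW, INITIALIZED, AUTHENTICATED, IN_MEETING }

    private Stage stage = Stage.NEW;

    /** Moves forward exactly one stage; skipping or repeating a stage throws. */
    synchronized void advance(Stage next) {
        if (next.ordinal() != stage.ordinal() + 1) {
            throw new IllegalStateException("Cannot go from " + stage + " to " + next);
        }
        stage = next;
    }

    /** True only after authentication and before a meeting is active. */
    synchronized boolean canJoinOrStart() {
        return stage == Stage.AUTHENTICATED;
    }

    /** After leaving, return to AUTHENTICATED so another join/start is allowed. */
    synchronized void onMeetingLeft() {
        if (stage == Stage.IN_MEETING) {
            stage = Stage.AUTHENTICATED;
        }
    }
}
```

Call `advance` from success callbacks rather than when a request is issued, so the guard reflects confirmed state.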

## 4) Confirm Event/State Handling

- Correlate meeting/session state changes with participant identity and role.
- Handle reconnect and waiting-room transitions explicitly.
- Keep callback/promise/event handlers idempotent so repeated events do not trigger duplicate actions.
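
One way to meet these checks is to track the last state per participant, drop repeated events, and separate first-join setup from a resume after reconnect. A minimal sketch; `MeetingStateTracker`, the state names, and the action strings are hypothetical stand-ins for the SDK's status values and your own UI logic.

```java
import java.util.ArrayList;
import java.util.HashMap;
import java.util.HashSet;
import java.util.List;
import java.util.Map;
import java.util.Set;

/** Hypothetical idempotent state handler; not an SDK type. */
final class MeetingStateTracker {
    // Assumed names; map the SDK's real status values onto these.
    enum State { CONNECTING, WAITING_ROOM, IN_MEETING, RECONNECTING, ENDED }

    private final Map<String, State> lastState = new HashMap<>();
    private final Set<String> setupDone = new HashSet<>();
    final List<String> actions = new ArrayList<>(); // stands in for real side effects

    /** Returns false when the event repeats the participant's current state. */
    synchronized boolean onState(String participantId, String role, State next) {
        State previous = lastState.put(participantId, next);
        if (previous == next) {
            return false;
        }
        switch (next) {
            case WAITING_ROOM:
                actions.add("show-waiting:" + participantId);
                break;
            case RECONNECTING:
                actions.add("show-reconnecting:" + participantId);
                break;
            case IN_MEETING:
                // Set.add is true only the first time, so setup runs once per meeting.
                actions.add(setupDone.add(participantId)
                        ? "setup:" + participantId + ":" + role
                        : "resume:" + participantId);
                break;
            case ENDED:
                setupDone.remove(participantId); // allow setup again on the next join
                actions.add("cleanup:" + participantId);
                break;
            default:
                break; // CONNECTING needs no action here
        }
        return true;
    }
}
```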

## 5) Confirm Cleanup + Upgrade Posture

- Leave the meeting and release SDK resources cleanly.
- Remove listeners/subscriptions during component/app teardown.
- Re-check the quarterly minimum-version enforcement windows before releasing updates.
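
Cleanup is easier to get right when each setup step registers its undo step at the same time. A minimal sketch, assuming teardown should run in reverse order of setup; `TeardownScope` is a hypothetical helper, and the real leave/remove/release calls go inside the registered `Runnable`s.

```java
import java.util.ArrayDeque;
import java.util.Deque;

/** Hypothetical helper pairing each setup step with its undo step; not an SDK type. */
final class TeardownScope implements AutoCloseable {
    private final Deque<Runnable> undoSteps = new ArrayDeque<>();

    /** Runs setup now; records undo only if setup did not throw. */
    synchronized void use(Runnable setup, Runnable undo) {
        setup.run();
        undoSteps.push(undo);
    }

    /** Runs undo steps last-in-first-out; a second call finds nothing to run. */
    @Override
    public synchronized void close() {
        RuntimeException firstFailure = null;
        Runnable undo;
        while ((undo = undoSteps.poll()) != null) {
            try {
                undo.run();
            } catch (RuntimeException e) {
                // Keep going so one failure does not leak the remaining resources.
                if (firstFailure == null) {
                    firstFailure = e;
                } else {
                    firstFailure.addSuppressed(e);
                }
            }
        }
        if (firstFailure != null) {
            throw firstFailure;
        }
    }
}
```

Registering init, then listeners, then join makes `close()` leave the meeting, remove listeners, and release the SDK, in that order.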

## 6) Quick Probes

- Init/auth succeeds before join/start attempt.
- Join/start flow completes once on target platform without stale state.
- Core media controls (audio/video/share) respond to expected events.
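
These probes can be checked against an ordered log of events recorded during a test run. A sketch under the assumption that your app logs its own labels; `ProbeCheck` and every event label (`init_ok`, `auth_ok`, `join_attempt`, `joined`, `audio_changed`, and so on) are hypothetical, not SDK event names.

```java
import java.util.ArrayList;
import java.util.Collections;
import java.util.List;

/** Hypothetical checker for an app-recorded event log; labels are assumptions. */
final class ProbeCheck {
    /** Returns one message per failed probe; an empty list means all passed. */
    static List<String> failures(List<String> events) {
        List<String> failed = new ArrayList<>();
        int init = events.indexOf("init_ok");
        int auth = events.indexOf("auth_ok");
        int attempt = events.indexOf("join_attempt");
        // indexOf returns -1 for a missing event, which also breaks this ordering.
        if (!(init >= 0 && init < auth && auth < attempt)) {
            failed.add("init/auth did not precede join/start");
        }
        if (Collections.frequency(events, "joined") != 1) {
            failed.add("join/start did not complete exactly once");
        }
        for (String media : new String[] {"audio", "video", "share"}) {
            if (!events.contains(media + "_changed")) {
                failed.add("no " + media + " event observed");
            }
        }
        return failed;
    }
}
```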

## 7) Fast Decision Tree

- 401/signature errors -> check backend signature claims, clock skew, and mismatched app credentials.
- UI loads but cannot join -> check for a wrong role, ZAK, or password field, or invalid meeting data.
- Duplicate or missing events -> check for listeners attached multiple times or detached too early.
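
For the 401/signature branch, decoding the token's time claims quickly separates clock problems from credential problems. A minimal sketch, assuming the token is a JWT with integer `iat` and `exp` claims in seconds; `JwtTimeCheck` and `allowedSkewSec` are hypothetical. It does not verify the signature.

```java
import java.nio.charset.StandardCharsets;
import java.util.Base64;
import java.util.regex.Matcher;
import java.util.regex.Pattern;

/** Hypothetical debugging aid; inspects time claims only, not the signature. */
final class JwtTimeCheck {
    static String diagnose(String jwt, long nowSec, long allowedSkewSec) {
        String[] parts = jwt.split("\\.");
        if (parts.length != 3) {
            return "malformed token";
        }
        String payload = new String(
                Base64.getUrlDecoder().decode(parts[1]), StandardCharsets.UTF_8);
        // Assumption: iat and exp are integer seconds since the epoch.
        Long iat = claim(payload, "iat");
        Long exp = claim(payload, "exp");
        if (iat == null || exp == null) {
            return "missing iat/exp";
        }
        if (iat > nowSec + allowedSkewSec) {
            return "iat in the future: check clock skew";
        }
        if (exp <= nowSec) {
            return "token expired";
        }
        return "times ok: check other claims and credentials";
    }

    /** Regex lookup of a numeric claim; returns null when it is absent. */
    private static Long claim(String json, String name) {
        Matcher m = Pattern.compile("\"" + name + "\"\\s*:\\s*(\\d+)").matcher(json);
        return m.find() ? Long.valueOf(m.group(1)) : null;
    }
}
```

A backend that writes milliseconds instead of seconds also lands in the "iat in the future" case.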

## 8) Source Checkpoints

### Official docs

- https://developers.zoom.us/docs/meeting-sdk/android/
- https://marketplacefront.zoom.us/sdk/meeting/android/index.html

### Raw docs in repo

- `raw-docs/developers.zoom.us/docs/meeting-sdk/android/`
- `raw-docs/marketplacefront.zoom.us/sdk/meeting-sdk/android/`
