---
name: zoom-meeting-sdk-android
description: |
  Zoom Meeting SDK for native Android apps. Use when embedding Zoom meetings in an Android app with
  default/custom UI, PKCE + SDK auth, join/start flows, and Meeting SDK API integration.
user-invocable: false
triggers:
  - "meeting sdk android"
  - "zoom android sdk"
  - "android default ui"
  - "android custom ui"
  - "join meeting android"
  - "start meeting android"
---

# Zoom Meeting SDK (Android)

Use this skill when building Android apps with embedded Zoom meeting capabilities.

## Start Here

1. [android.md](android.md)
2. [concepts/lifecycle-workflow.md](concepts/lifecycle-workflow.md)
3. [concepts/architecture.md](concepts/architecture.md)
4. [examples/join-start-pattern.md](examples/join-start-pattern.md)
5. [scenarios/high-level-scenarios.md](scenarios/high-level-scenarios.md)
6. [references/android-reference-map.md](references/android-reference-map.md)
7. [references/environment-variables.md](references/environment-variables.md)
8. [references/versioning-and-compatibility.md](references/versioning-and-compatibility.md)
9. [troubleshooting/common-issues.md](troubleshooting/common-issues.md)

## Routing Notes

- Start with the **default UI** to validate your first successful join/start.
- Move to **custom UI** once auth, meeting state transitions, and permissions are stable.
- For signature or JWT errors, chain with [../../oauth/SKILL.md](../../oauth/SKILL.md) and [../references/signature-playbook.md](../references/signature-playbook.md).
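
When triaging a signature/JWT problem, it can help to rebuild and check a token outside the app. This is a minimal sketch, assuming the SDK token is an HS256-signed JWT with `appKey`, `iat`, `exp`, and `tokenExp` claims in epoch seconds; confirm the claim names and allowed lifetimes against the signature playbook and the Zoom docs. `SdkJwt` and its methods are hypothetical helpers, not part of the Meeting SDK.

```java
import java.nio.charset.StandardCharsets;
import java.security.GeneralSecurityException;
import java.security.MessageDigest;
import java.util.Base64;
import javax.crypto.Mac;
import javax.crypto.spec.SecretKeySpec;

// Hypothetical helper for backend or local debugging; not a Zoom SDK class.
final class SdkJwt {
    // JWT segments use base64url without padding.
    private static final Base64.Encoder B64 = Base64.getUrlEncoder().withoutPadding();

    private SdkJwt() {}

    // Builds header.payload.signature. Claim names are assumptions.
    // Assumes clientId contains no characters that need JSON escaping.
    static String sign(String clientId, String secret, long iatSeconds, long ttlSeconds) {
        long exp = iatSeconds + ttlSeconds;
        String header = "{\"alg\":\"HS256\",\"typ\":\"JWT\"}";
        String payload = "{\"appKey\":\"" + clientId + "\",\"iat\":" + iatSeconds
                + ",\"exp\":" + exp + ",\"tokenExp\":" + exp + "}";
        String signingInput = encode(header) + "." + encode(payload);
        return signingInput + "." + hmac(signingInput, secret);
    }

    // True only if the token has three segments and its signature matches this secret.
    // Does not check expiry or any other claim.
    static boolean signatureMatches(String token, String secret) {
        String[] parts = token.split("\\.", -1);
        if (parts.length != 3) {
            return false;
        }
        String expected = hmac(parts[0] + "." + parts[1], secret);
        return MessageDigest.isEqual(
                expected.getBytes(StandardCharsets.US_ASCII),
                parts[2].getBytes(StandardCharsets.US_ASCII));
    }

    // Returns the decoded payload JSON so claims can be inspected by eye.
    // Assumes a well-formed three-segment token.
    static String payloadOf(String token) {
        byte[] raw = Base64.getUrlDecoder().decode(token.split("\\.", -1)[1]);
        return new String(raw, StandardCharsets.UTF_8);
    }

    private static String encode(String json) {
        return B64.encodeToString(json.getBytes(StandardCharsets.UTF_8));
    }

    // HMAC-SHA256 over the signing input, returned as base64url.
    private static String hmac(String input, String secret) {
        try {
            Mac mac = Mac.getInstance("HmacSHA256");
            mac.init(new SecretKeySpec(secret.getBytes(StandardCharsets.UTF_8), "HmacSHA256"));
            return B64.encodeToString(mac.doFinal(input.getBytes(StandardCharsets.UTF_8)));
        } catch (GeneralSecurityException e) {
            throw new IllegalStateException("HmacSHA256 unavailable", e);
        }
    }
}
```

If `signatureMatches` returns false, suspect the secret or a corrupted token. If it returns true, inspect `payloadOf(token)` for a wrong client ID or timestamps written in milliseconds. Keep signing on a backend so the secret never ships inside the APK.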

## Key Sources

- Docs: https://developers.zoom.us/docs/meeting-sdk/android/
- API reference: https://marketplacefront.zoom.us/sdk/meeting/android/index.html
- Broader guide: [../SKILL.md](../SKILL.md)

## Operations

- [RUNBOOK.md](RUNBOOK.md) - 5-minute preflight and debugging checklist.
