# Meeting SDK Android Guide

## Scope

This guide covers Android Meeting SDK integration: default UI, custom UI, authentication, starting and joining meetings, and in-meeting feature modules.

## Validation Snapshot

- Crawled docs paths include: `get-started`, `integrate`, `start-join-mtg-webinar`, `default-ui`, `custom-ui`, `resource/error-codes`.
- The API reference snapshot includes class, interface, and function maps from the `index.html`, `annotated.html`, `classes.html`, `files.html`, and `functions*` pages.
- Local package checked: `zoom-sdk-android-6.7.5.37500` (contains `mobilertc.aar`, sample apps, dynamic sample modules).

## Practical Guidance

1. Initialize and authenticate the SDK.
2. Get a first successful join working in the default UI.
3. Add feature flags, settings, and error handling.
4. Move to custom UI only when you need UX control that the default UI does not provide.
5. Add observability for meeting status changes and SDK callback failures.
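
Steps 1, 2, and 5, plus the error handling in step 3, can be sketched as a small state machine that blocks a join until authentication succeeds and records every transition. This is a minimal sketch, not the SDK's API: `MeetingFlow`, `SdkGateway`, its two methods, the state names, and the convention that result code `0` means success are all hypothetical. It also assumes callbacks arrive on a single thread. Map the gateway onto the real SDK calls and the codes listed under `resource/error-codes`.

```java
import java.util.ArrayList;
import java.util.List;
import java.util.function.IntConsumer;

/** Hypothetical coordinator that allows a join only after auth succeeds. */
class MeetingFlow {

    /** Hypothetical adapter over the real SDK calls; not part of the Meeting SDK. */
    interface SdkGateway {
        void initializeAndAuth(String sdkToken, IntConsumer onResult);

        void joinWithDefaultUi(String meetingNumber, String displayName, IntConsumer onResult);
    }

    /** Hypothetical app-level states, not the SDK's own status values. */
    enum State { IDLE, AUTHENTICATING, READY, JOINING, IN_MEETING }

    // Assumption: the adapter reports 0 on success and an error code otherwise.
    private static final int OK = 0;

    private final SdkGateway gateway;
    private final List<String> events = new ArrayList<>();
    // Assumption: callbacks arrive on one thread, so no locking is used.
    private State state = State.IDLE;

    MeetingFlow(SdkGateway gateway) {
        this.gateway = gateway;
    }

    /** Step 1: a failed auth returns to IDLE so the caller can retry. */
    void authenticate(String sdkToken) {
        require(State.IDLE);
        moveTo(State.AUTHENTICATING, "auth requested");
        gateway.initializeAndAuth(sdkToken, code ->
                moveTo(code == OK ? State.READY : State.IDLE, "auth code=" + code));
    }

    /** Step 2: a failed join returns to READY (assumes auth is still valid). */
    void join(String meetingNumber, String displayName) {
        require(State.READY);
        moveTo(State.JOINING, "join requested");
        gateway.joinWithDefaultUi(meetingNumber, displayName, code ->
                moveTo(code == OK ? State.IN_MEETING : State.READY, "join code=" + code));
    }

    State state() {
        return state;
    }

    /** Returns a copy of the recorded transitions. */
    List<String> events() {
        return new ArrayList<>(events);
    }

    /** Rejects calls made out of order, such as a join before auth completes. */
    private void require(State expected) {
        if (state != expected) {
            throw new IllegalStateException("Expected " + expected + " but was " + state);
        }
    }

    /** Step 5: record each transition with its reason, including result codes. */
    private void moveTo(State next, String reason) {
        events.add(state + " -> " + next + " (" + reason + ")");
        state = next;
    }
}
```

Keeping SDK calls behind a gateway lets you test the ordering and failure paths with a fake implementation. Note that the event log never includes the token.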
