# Android Architecture

## Layer Model

- App UI layer (Activity/Fragment/Compose wrapper).
- Meeting orchestration layer (init/auth/join/start state machine).
- SDK facade layer (`mobilertc.aar` interfaces and controllers).
- Backend signing service (short-lived signature/JWT issuance).
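
The backend signing service is the only layer that touches the secret. A minimal sketch of short-lived JWT issuance, assuming HS256 signing: the class name `MeetingJwtSigner`, the claim names (`appKey`, `mn`, `role`, `iat`, `exp`, `tokenExp`), and the role values are assumptions here and should be checked against the current Zoom Meeting SDK auth documentation.

```java
import java.nio.charset.StandardCharsets;
import java.security.GeneralSecurityException;
import java.util.Base64;
import javax.crypto.Mac;
import javax.crypto.spec.SecretKeySpec;

/** Hypothetical server-side signer. Runs on the backend, never in the Android app. */
final class MeetingJwtSigner {
    private static final Base64.Encoder B64 = Base64.getUrlEncoder().withoutPadding();

    private final String clientId;
    private final byte[] secret;
    private final long ttlSeconds;

    MeetingJwtSigner(String clientId, String secret, long ttlSeconds) {
        this.clientId = clientId;
        this.secret = secret.getBytes(StandardCharsets.UTF_8);
        this.ttlSeconds = ttlSeconds;
    }

    /** Returns header.payload.signature. The clock is a parameter so output is testable. */
    String sign(String meetingNumber, int role, long nowEpochSeconds) {
        // Digits only: the value is concatenated into JSON below.
        if (!meetingNumber.matches("[0-9]+")) {
            throw new IllegalArgumentException("meeting number must be numeric");
        }
        // Assumption: 0 = participant, 1 = host.
        if (role != 0 && role != 1) {
            throw new IllegalArgumentException("unsupported role");
        }
        long exp = nowEpochSeconds + ttlSeconds;
        String header = "{\"alg\":\"HS256\",\"typ\":\"JWT\"}";
        // Assumption: claim names are illustrative; clientId is trusted server config.
        String payload = "{\"appKey\":\"" + clientId + "\",\"mn\":\"" + meetingNumber
                + "\",\"role\":" + role + ",\"iat\":" + nowEpochSeconds
                + ",\"exp\":" + exp + ",\"tokenExp\":" + exp + "}";
        String signingInput = encode(header) + "." + encode(payload);
        return signingInput + "." + B64.encodeToString(hmacSha256(signingInput));
    }

    private static String encode(String json) {
        return B64.encodeToString(json.getBytes(StandardCharsets.UTF_8));
    }

    private byte[] hmacSha256(String input) {
        try {
            Mac mac = Mac.getInstance("HmacSHA256");
            mac.init(new SecretKeySpec(secret, "HmacSHA256"));
            return mac.doFinal(input.getBytes(StandardCharsets.UTF_8));
        } catch (GeneralSecurityException e) {
            throw new IllegalStateException("HmacSHA256 unavailable", e);
        }
    }
}
```

The endpoint that wraps this signer should derive `role` from the authenticated user rather than trust a value sent by the app. A production service would typically use a maintained JWT library instead of assembling the JSON by hand.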

## Reference Flow

```text
Android UI -> App Meeting Service -> Backend Signature API -> Zoom Meeting SDK
      ^                    |                    |                   |
      |                    v                    v                   v
  User actions       Session state store   Token/role policy   Meeting callbacks
```
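
One way to read this flow in code: the App Meeting Service fetches a signature from the backend, hands it to the SDK facade, and turns SDK callbacks into session state for the UI. A minimal sketch of the join path, assuming hypothetical types (`SignatureApi`, `MeetingSdkFacade`, `MeetingService`, `SessionState`). None of these are `mobilertc.aar` APIs; the facade implementation is where the real SDK calls would live.

```java
import java.util.function.Consumer;

// Hypothetical state names for the orchestration state machine.
enum SessionState { IDLE, FETCHING_SIGNATURE, INITIALIZING, JOINING, IN_MEETING, FAILED }

/** Hypothetical client for the backend signature API. Throws on failure. */
interface SignatureApi {
    String fetchSignature(String meetingNumber);
}

/** Hypothetical wrapper around the SDK; callbacks report success or failure. */
interface MeetingSdkFacade {
    void initialize(String signature, Consumer<Boolean> onResult);
    void join(String meetingNumber, Consumer<Boolean> onResult);
}

/** Assumption: all calls and callbacks run on one background thread. */
final class MeetingService {
    private final SignatureApi signatureApi;
    private final MeetingSdkFacade sdk;
    private final Consumer<SessionState> observer;
    private SessionState state = SessionState.IDLE;

    MeetingService(SignatureApi signatureApi, MeetingSdkFacade sdk,
                   Consumer<SessionState> observer) {
        this.signatureApi = signatureApi;
        this.sdk = sdk;
        this.observer = observer;
    }

    /** Returns false if a session is already in progress (for example, a double tap). */
    boolean join(String meetingNumber) {
        if (state != SessionState.IDLE && state != SessionState.FAILED) {
            return false;
        }
        moveTo(SessionState.FETCHING_SIGNATURE);
        String signature;
        try {
            signature = signatureApi.fetchSignature(meetingNumber);
        } catch (RuntimeException e) {
            moveTo(SessionState.FAILED);
            return true;
        }
        moveTo(SessionState.INITIALIZING);
        sdk.initialize(signature, initialized -> {
            if (!initialized) {
                moveTo(SessionState.FAILED);
                return;
            }
            // Join only after the SDK reports a successful init.
            moveTo(SessionState.JOINING);
            sdk.join(meetingNumber, joined ->
                    moveTo(joined ? SessionState.IN_MEETING : SessionState.FAILED));
        });
        return true;
    }

    /** Records the new state and notifies the UI-facing observer. */
    private void moveTo(SessionState next) {
        state = next;
        observer.accept(next);
    }
}
```

The UI only calls `join` and renders `SessionState`; it never sees the signature. Because both dependencies are interfaces, the state machine can be unit tested with fakes and no device.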

## Why This Split

- Keeps the SDK secret server-side, so it never ships inside the APK.
- Keeps auth/security logic out of the UI layer.
- Enables a deterministic retry policy for join/start failures, because one layer owns the session state.
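
A retry policy is deterministic when the decision depends only on the failure type and the attempt count. A minimal sketch using capped exponential backoff, assuming hypothetical names (`RetryPolicy`, `FailureKind`) and assuming the facade layer maps SDK error codes onto these failure categories.

```java
import java.util.OptionalLong;

// Hypothetical categories; these are not SDK error codes.
enum FailureKind { NETWORK, SIGNATURE_EXPIRED, WRONG_PASSCODE }

/** Hypothetical policy: the same inputs always produce the same decision. */
final class RetryPolicy {
    private final int maxAttempts;
    private final long baseDelayMillis;
    private final long maxDelayMillis;

    RetryPolicy(int maxAttempts, long baseDelayMillis, long maxDelayMillis) {
        this.maxAttempts = maxAttempts;
        this.baseDelayMillis = baseDelayMillis;
        this.maxDelayMillis = maxDelayMillis;
    }

    /** Delay before the next attempt, or empty to stop. failedAttempts starts at 1. */
    OptionalLong nextDelayMillis(FailureKind kind, int failedAttempts) {
        if (failedAttempts >= maxAttempts) {
            return OptionalLong.empty();
        }
        switch (kind) {
            case NETWORK:
                return OptionalLong.of(backoff(failedAttempts));
            case SIGNATURE_EXPIRED:
                // No wait; the caller is expected to fetch a fresh signature first.
                return OptionalLong.of(0);
            default:
                // Needs user input, so an automatic retry cannot succeed.
                return OptionalLong.empty();
        }
    }

    /** Doubles the base delay for each failure after the first, up to the cap. */
    private long backoff(int failedAttempts) {
        long delay = baseDelayMillis;
        for (int i = 1; i < failedAttempts && delay < maxDelayMillis; i++) {
            delay *= 2;
        }
        return Math.min(delay, maxDelayMillis);
    }
}
```

With `new RetryPolicy(5, 500, 4000)`, consecutive network failures wait 500, 1000, 2000, and 4000 ms, and the fifth failure stops. Jitter is left out to keep the schedule reproducible; if many clients may retry at once, it can be added through an injected random source.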
