# Android Lifecycle Workflow

## Core Sequence

1. Boot the app and precheck permissions (camera, microphone, and notifications, as needed).
2. Initialize the SDK (`InitSDK`-style flow in the Android layer).
3. Authenticate for SDK access (non-login/API-user paths or the signed flow).
4. Send the join or start meeting request.
5. Handle in-meeting events (audio, video, chat, share, breakout rooms (BO), and recording, where enabled).
6. Leave or end the meeting, then release resources and clean up.
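
The sequence above can be enforced with a small app-side state guard, so that a join request cannot be sent before initialization and auth have succeeded. This is a minimal sketch: `MeetingLifecycle`, `Stage`, and all method names are hypothetical and are not SDK types. It assumes the steps run strictly in order and that cleanup may be triggered from any step.

```java
/** Hypothetical app-side guard for the lifecycle order; not part of the SDK. */
final class MeetingLifecycle {

    /** A starting state plus one stage per step, declared in execution order. */
    enum Stage {
        CREATED,
        PERMISSIONS_CHECKED, // step 1
        SDK_INITIALIZED,     // step 2
        AUTHENTICATED,       // step 3
        JOIN_REQUESTED,      // step 4
        IN_MEETING,          // step 5
        RELEASED             // step 6
    }

    private Stage stage = Stage.CREATED;

    synchronized Stage stage() {
        return stage;
    }

    /** Moves forward exactly one stage; skipped or repeated steps are rejected. */
    synchronized void advanceTo(Stage next) {
        // Assumption: steps are strictly sequential.
        if (next.ordinal() != stage.ordinal() + 1) {
            throw new IllegalStateException("Cannot move from " + stage + " to " + next);
        }
        stage = next;
    }

    /**
     * Marks the lifecycle as released from any stage.
     * Returns true only on the first transition, so cleanup runs once.
     */
    synchronized boolean release() {
        if (stage == Stage.RELEASED) {
            return false;
        }
        stage = Stage.RELEASED;
        return true;
    }
}
```

Call `advanceTo` from the success path of each step, and wrap cleanup in `if (lifecycle.release()) { ... }` so that a normal leave and an early failure cannot both run it. The methods are `synchronized` in case callbacks arrive on different threads.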

## Failure Domains

- Initialization errors (SDK state, app configuration, package conflicts).
- Auth/signature mismatches (expired token, role mismatch, malformed payload).
- Join/start parameter mismatches (meeting number, passcode, meeting type).
- Device/media state mismatches (permissions, audio route, camera availability).
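
One way to use these domains is to tag every failure with its domain before logging it, so that triage starts in the right place. The sketch below is illustrative only: `FailureTriage`, `Domain`, `Cause`, and the log format are hypothetical, and mapping real SDK error codes onto `Cause` values is left to the app.

```java
/** Hypothetical triage helper; these names are not SDK types or error codes. */
final class FailureTriage {

    /** The four failure domains. */
    enum Domain { INITIALIZATION, AUTH, JOIN_PARAMETERS, DEVICE_MEDIA }

    /** Each listed cause carries the domain it belongs to. */
    enum Cause {
        SDK_STATE(Domain.INITIALIZATION),
        APP_CONFIG(Domain.INITIALIZATION),
        PACKAGE_CONFLICT(Domain.INITIALIZATION),
        EXPIRED_TOKEN(Domain.AUTH),
        ROLE_MISMATCH(Domain.AUTH),
        MALFORMED_PAYLOAD(Domain.AUTH),
        MEETING_NUMBER(Domain.JOIN_PARAMETERS),
        PASSCODE(Domain.JOIN_PARAMETERS),
        MEETING_TYPE(Domain.JOIN_PARAMETERS),
        PERMISSIONS(Domain.DEVICE_MEDIA),
        AUDIO_ROUTE(Domain.DEVICE_MEDIA),
        CAMERA_AVAILABILITY(Domain.DEVICE_MEDIA);

        final Domain domain;

        Cause(Domain domain) {
            this.domain = domain;
        }
    }

    private FailureTriage() {}

    /** Builds a log line in an assumed "[DOMAIN] CAUSE: detail" format. */
    static String describe(Cause cause, String detail) {
        return "[" + cause.domain + "] " + cause + ": " + detail;
    }
}
```

For example, `FailureTriage.describe(FailureTriage.Cause.EXPIRED_TOKEN, "join aborted")` returns `[AUTH] EXPIRED_TOKEN: join aborted`. Storing the domain on the enum constant means a new cause does not compile until it is assigned a domain.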
