# Android Join/Start Pattern

## Join (attendee)

1. Backend creates short-lived SDK signature/JWT.
2. App initializes SDK and verifies init callback success.
3. App executes join with normalized meeting number + passcode.
4. App subscribes to meeting status callbacks before join call returns.
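
The ordering of the join steps can be sketched as follows. This is a minimal sketch, assuming a hypothetical `JoinClient` wrapper around the SDK. `JoinClient`, `JoinFlow`, their methods, and the string status values are illustrative, not Zoom API names.

```java
import java.util.function.Consumer;

// Hypothetical wrapper around the Meeting SDK; these are not Zoom API names.
interface JoinClient {
    void initialize(String jwt, Consumer<Boolean> onInitResult);
    void addStatusListener(Consumer<String> listener);
    void join(String meetingNumber, String passcode);
}

// Hypothetical helper that enforces the init -> subscribe -> join order.
class JoinFlow {
    static void run(JoinClient client, String jwt, String rawMeetingNumber,
                    String passcode, Consumer<String> onStatus,
                    Consumer<String> onError) {
        // The JWT is assumed to come from the backend.
        client.initialize(jwt, ok -> {
            if (!ok) {
                // Stop here: join is never attempted after a failed init.
                onError.accept("SDK init failed");
                return;
            }
            // Register the listener first so early status events are observed.
            client.addStatusListener(onStatus);
            // Strip spaces, dashes, and any other non-digit characters.
            client.join(rawMeetingNumber.replaceAll("[^0-9]", ""), passcode);
        });
    }
}
```

Placing the join call inside the init callback makes it depend on init success instead of on timing.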

## Start (host)

1. Backend obtains the host token (`ZAK`) and creates a role-aware signature.
2. App runs the start flow and handles host-privilege errors explicitly.
3. App enables host-only features (recording, management controls) only when the user has host privileges.
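
One way to gate host-only features on the start result is sketched below, assuming the SDK was already initialized with the backend signature. `StartClient`, `StartResult`, `HostFeature`, and `StartFlow` are hypothetical. A real app would map the SDK's own error codes onto these outcomes.

```java
import java.util.EnumSet;
import java.util.Set;
import java.util.function.Consumer;

// Hypothetical outcomes and features; not Zoom API names.
enum StartResult { OK, NOT_HOST, FAILED }
enum HostFeature { RECORDING, MANAGEMENT_CONTROLS }

// Hypothetical wrapper around the SDK's start call, plus a host privilege check.
interface StartClient {
    void start(String meetingNumber, String zak, Consumer<StartResult> onResult);
    boolean hasHostPrivileges();
}

class StartFlow {
    static void run(StartClient client, String meetingNumber, String zak,
                    Consumer<Set<HostFeature>> enableFeatures,
                    Consumer<String> onError) {
        // Fail early if the backend did not return a host token.
        if (zak == null || zak.isEmpty()) {
            onError.accept("Missing ZAK");
            return;
        }
        client.start(meetingNumber, zak, result -> {
            switch (result) {
                case OK:
                    // Verify host privileges before enabling host-only features.
                    if (client.hasHostPrivileges()) {
                        enableFeatures.accept(EnumSet.allOf(HostFeature.class));
                    } else {
                        onError.accept("User lacks host privileges");
                    }
                    break;
                case NOT_HOST:
                    // Report privilege errors separately from other failures.
                    onError.accept("User lacks host privileges");
                    break;
                default:
                    onError.accept("Start failed");
            }
        });
    }
}
```

Host-only features stay disabled on every path except a successful start with verified host privileges.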

## Guardrails

- Do not hardcode the SDK secret in the app; generate signatures on the backend.
- Normalize meeting identifiers to digit-only strings.
- Treat SDK callbacks as asynchronous, and do not block the UI thread while waiting for them.
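
The normalization and threading guardrails might look like this minimal sketch. `Guardrails` and both helper methods are hypothetical, and the `ui` executor is assumed to run tasks on the main thread.

```java
import java.util.concurrent.Executor;
import java.util.function.Consumer;

// Hypothetical helpers; not part of the Meeting SDK.
class Guardrails {
    // Keeps only ASCII digits and rejects input that contains none.
    static String normalizeMeetingNumber(String raw) {
        String digits = raw.replaceAll("[^0-9]", "");
        if (digits.isEmpty()) {
            throw new IllegalArgumentException("Meeting number has no digits");
        }
        return digits; // "123 456-7890" -> "1234567890"
    }

    // Wraps a UI update so a callback hands it to the given executor
    // (assumed to target the main thread) instead of running it directly.
    static <T> Consumer<T> onUi(Executor ui, Consumer<T> update) {
        return value -> ui.execute(() -> update.accept(value));
    }
}
```

On Android, `new Handler(Looper.getMainLooper())::post` can serve as the `ui` executor. Updates then reach the main thread regardless of which thread delivered the callback.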
