# Android Reference Map

## Sources

- Docs: https://developers.zoom.us/docs/meeting-sdk/android/
- API Reference: https://marketplacefront.zoom.us/sdk/meeting/android/index.html

## Crawl Coverage Snapshot

- Docs pages captured: `70`
- API reference pages captured: `1003`
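
A later crawl can be checked against these counts to spot missing or newly added pages. A minimal sketch, assuming each captured page is saved as one `.md` file under hypothetical `docs/` and `api-reference/` directories (the directory and function names are illustrative):

```python
from pathlib import Path

# Counts come from the snapshot; the directory names are hypothetical.
SNAPSHOT = {"docs": 70, "api-reference": 1003}


def count_pages(root):
    """Count the Markdown files under root, recursively."""
    return sum(1 for path in Path(root).rglob("*.md") if path.is_file())


def coverage_delta(crawl_root):
    """Return (current count - snapshot count) for each section."""
    return {
        name: count_pages(Path(crawl_root) / name) - expected
        for name, expected in SNAPSHOT.items()
    }
```

A negative delta suggests an incomplete crawl or removed pages; a positive delta suggests new pages worth reviewing.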

## Key API Entry Pages

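These names match Doxygen's standard index pages, so the descriptions follow that convention.

- `index.md`: main page
- `annotated.md`: class list with brief descriptions
- `classes.md`: alphabetical class index
- `files.md`: file list
- `hierarchy.md`: class hierarchy
- `functions.md` and `functions_*`: class member index
- `functions_func_*`: member functions only
- `functions_vars_*`: member variables only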
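
The patterns overlap: `functions_*` also matches every `functions_func_*` and `functions_vars_*` page. A minimal sketch of matching a crawled filename to its most specific entry pattern, assuming shell-style glob semantics (`entry_pattern` and the sample filenames are hypothetical):

```python
from fnmatch import fnmatchcase

# Order matters: the narrower functions_func_* and functions_vars_* patterns
# must be tried before the broader functions_* pattern.
ENTRY_PATTERNS = [
    "index.md",
    "annotated.md",
    "classes.md",
    "files.md",
    "hierarchy.md",
    "functions.md",
    "functions_func_*",
    "functions_vars_*",
    "functions_*",
]


def entry_pattern(filename):
    """Return the first matching entry pattern, or None for other pages."""
    for pattern in ENTRY_PATTERNS:
        if fnmatchcase(filename, pattern):
            return pattern
    return None


# Hypothetical filenames, for illustration only.
print(entry_pattern("functions_func_b.md"))  # functions_func_*
print(entry_pattern("functions_b.md"))       # functions_*
```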

## Notable API Surface Areas

- Meeting lifecycle and service controllers
- Audio/video/share controllers
- Breakout room and webinar interfaces
- AI Companion / smart summary interfaces
- Raw data helpers and delegates

## Drift Signals to Watch

- Newly added AI Companion, smart summary, and avatar interfaces.
- Legacy helper names retained alongside newer, parallel interfaces.
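
Both signals can be approximated by diffing the class names from two crawls. A minimal sketch, assuming the names are already extracted and that case-insensitive substring matching is good enough; the keywords, `drift_report`, and the `Example*` class names are hypothetical, not SDK identifiers:

```python
# Assumption: relevant class names contain one of these substrings.
WATCH_KEYWORDS = ("aicompanion", "smartsummary", "avatar")


def drift_report(old_names, new_names):
    """Return (new names matching a keyword, helper names in both crawls)."""
    old, new = set(old_names), set(new_names)
    flagged = sorted(
        name for name in new - old
        if any(keyword in name.lower() for keyword in WATCH_KEYWORDS)
    )
    retained_helpers = sorted(
        name for name in old & new if "helper" in name.lower()
    )
    return flagged, retained_helpers


# Hypothetical class names, for illustration only.
previous = ["ExampleShareHelper", "ExampleAudioController"]
current = previous + ["ExampleSmartSummaryController", "ExampleChatController"]

flagged, retained = drift_report(previous, current)
print(flagged)   # ['ExampleSmartSummaryController']
print(retained)  # ['ExampleShareHelper']
```

Name matching only produces candidates; confirm in the API reference whether a retained helper actually has a parallel interface.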
