# Android Meeting SDK Environment Variables

| Variable | Required | Purpose | Where to find |
| --- | --- | --- | --- |
| `ZOOM_SDK_KEY` | Yes | SDK signing identity | Zoom Marketplace -> Meeting SDK app -> App Credentials |
| `ZOOM_SDK_SECRET` | Yes | Server-side signing secret | Zoom Marketplace -> Meeting SDK app -> App Credentials |
| `ZOOM_MEETING_NUMBER` | When joining or starting a meeting | Meeting identifier | Zoom invite / web portal / Meetings API |
| `ZOOM_MEETING_PASSWORD` | If the meeting has a passcode | Meeting passcode | Zoom invite details / Meetings API |
| `ZOOM_ROLE` | Yes | Signature role (`0` attendee, `1` host) | App business logic |
| `ZOOM_ZAK` | When starting a meeting as host | Host authorization token (Zoom Access Key) | Zoom REST API token flow |
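
The `Required` column depends on whether the user joins or starts a meeting, so it can help to check the variables before any SDK call. This is a minimal backend sketch: the helper `find_config_errors` and the `"join"` / `"start"` action names are hypothetical.

```python
import os
from typing import List, Mapping

# Variables marked "Yes" in the table.
ALWAYS_REQUIRED = ("ZOOM_SDK_KEY", "ZOOM_SDK_SECRET", "ZOOM_ROLE")


def find_config_errors(env: Mapping[str, str], action: str) -> List[str]:
    """Hypothetical helper: list configuration problems for an action."""
    if action not in ("join", "start"):  # assumed action names
        raise ValueError("action must be 'join' or 'start'")

    # Both joining and starting need a meeting number.
    required = [*ALWAYS_REQUIRED, "ZOOM_MEETING_NUMBER"]
    if action == "start":
        required.append("ZOOM_ZAK")  # only the host start flow needs a ZAK

    # Unset and empty values both count as missing.
    errors = [f"missing {name}" for name in required if not env.get(name)]

    role = env.get("ZOOM_ROLE")
    if role and role not in ("0", "1"):
        errors.append("ZOOM_ROLE must be 0 (attendee) or 1 (host)")
    return errors


if __name__ == "__main__":
    for problem in find_config_errors(os.environ, "join"):
        print(problem)
```

`ZOOM_MEETING_PASSWORD` is left unchecked because whether it is needed depends on the meeting's own settings.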

## Notes

- Generate signatures server-side only; a secret bundled in an APK can be extracted, so never ship `ZOOM_SDK_SECRET` in the app.
- Keep the mobile client a consumer of short-lived tokens, not a holder of secrets.
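
These notes can be sketched as a backend function that signs a short-lived token and hands only the result to the app. The signature is an HS256 JWT keyed with `ZOOM_SDK_SECRET`. The claim names (`sdkKey`, `mn`, `role`, `iat`, `exp`, `tokenExp`) and the two-hour lifetime follow the Meeting SDK signature examples, and the helper `make_signature` is hypothetical.

```python
import base64
import hashlib
import hmac
import json
import time
from typing import Optional


def b64url(data: bytes) -> str:
    """Base64url-encode without padding, as JWT segments require."""
    return base64.urlsafe_b64encode(data).rstrip(b"=").decode("ascii")


def make_signature(
    sdk_key: str,
    sdk_secret: str,
    meeting_number: str,
    role: int,
    ttl_seconds: int = 7200,  # 2 hours
    now: Optional[int] = None,  # injectable clock for testing
) -> str:
    """Hypothetical helper: build an HS256 JWT on the server."""
    if role not in (0, 1):
        raise ValueError("role must be 0 (attendee) or 1 (host)")

    issued_at = int(time.time()) if now is None else now
    expires_at = issued_at + ttl_seconds
    header = {"alg": "HS256", "typ": "JWT"}
    payload = {
        "sdkKey": sdk_key,
        "mn": meeting_number,
        "role": role,
        "iat": issued_at,
        "exp": expires_at,
        "tokenExp": expires_at,
    }

    # The signing input is "<header>.<payload>", each segment encoded.
    signing_input = ".".join(
        b64url(json.dumps(part, separators=(",", ":")).encode("utf-8"))
        for part in (header, payload)
    )
    digest = hmac.new(
        sdk_secret.encode("utf-8"), signing_input.encode("ascii"), hashlib.sha256
    ).digest()
    return f"{signing_input}.{b64url(digest)}"
```

The payload is encoded, not encrypted, so anyone holding the token can read its claims; the secret only keys the HMAC and never appears in the token. In practice the backend would authenticate the caller and choose `role` itself instead of trusting a value sent by the client.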
