# Android Versioning and Compatibility

## Observed Versions

- Local SDK package: `v6.7.5.37500`
- Docs baseline: the Meeting SDK Android docs tree that was current at the time of this crawl.

## Compatibility Practices

- Pin the exact SDK artifact version in Gradle rather than a dynamic version or range.
- Track enum and interface additions between releases.
- Validate custom UI flows after each SDK update, since they are more likely to break than the default UI.
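
The pinning and tracking practices can be automated as a pre-upgrade check. The following is a minimal sketch, assuming dependencies use `group:name:version` notation with purely numeric versions, and assuming you already export each release's enum and interface members as name sets. The function names, the `com.example:meeting-sdk` coordinate, and the `Example*` types are hypothetical placeholders, not real Meeting SDK identifiers.

```python
import re

# Assumption: an exact pin is purely numeric, such as "6.7.5.37500".
# Dynamic selectors ("6.7.+", "latest.release") and ranges ("[6.7,6.8)") do not match.
EXACT_VERSION = re.compile(r"\d+(\.\d+)+")


def is_exact_pin(coordinate: str) -> bool:
    """Return True if a group:name:version coordinate uses a fixed numeric version."""
    parts = coordinate.split(":")
    return len(parts) == 3 and EXACT_VERSION.fullmatch(parts[2]) is not None


def added_members(old: dict, new: dict) -> dict:
    """Map each type in `new` to the sorted members that `old` did not have."""
    additions = {}
    for type_name, members in new.items():
        # A type missing from `old` is treated as having no members, so all are reported.
        added = members - old.get(type_name, set())
        if added:
            additions[type_name] = sorted(added)
    return additions


# Hypothetical coordinate and API snapshots, for illustration only.
previous = {"ExampleStatus": {"IDLE", "CONNECTED"}}
candidate = {
    "ExampleStatus": {"IDLE", "CONNECTED", "RECONNECTING"},
    "ExampleListener": {"onExampleEvent"},
}

print(is_exact_pin("com.example:meeting-sdk:6.7.5.37500"))  # True
print(is_exact_pin("com.example:meeting-sdk:6.7.+"))  # False
print(added_members(previous, candidate))
```

A non-empty result points to the branches over enum values and the interface implementations worth reviewing before the pin is moved.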

## Contradiction/Drift Notes

- The docs contain both legacy and current path variants (`add-features` vs `custom-ui/default-ui` sections).
- Some page titles include suffix artifacts (for example, `| MSDK | And`). These indicate doc-generation inconsistencies, not functional API differences.
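
Because the title suffixes carry no API meaning, they can be dropped before comparing pages across crawls. This is a minimal sketch, assuming the artifact always starts at `| MSDK` and runs to the end of the title; the function name and sample title are hypothetical.

```python
# Assumption: everything from this marker onward is a doc-generation artifact.
SUFFIX_MARKER = "| MSDK"


def strip_title_suffix(title: str) -> str:
    """Return the text before the suffix marker, without trailing whitespace."""
    # partition() returns the whole string as the first item when the marker is absent.
    head, _, _ = title.partition(SUFFIX_MARKER)
    return head.rstrip()


# Hypothetical page title, for illustration only.
print(strip_title_suffix("Example page | MSDK | And"))  # Example page
```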
