# Android High-Level Scenarios

## Scenario 1: Field-service meeting embed

- Technician app embeds the meeting using the SDK's default UI.
- Fetches attendee join tokens from the backend.
- Adds device telemetry and service-quality diagnostics.
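
The backend token step can be sketched as a small provider that reuses a token until it nears expiry. This is a minimal sketch, not Zoom SDK API: `JoinToken`, `TokenBackend`, `JoinTokenProvider`, and the 60-second refresh margin are hypothetical, and it assumes the backend returns an expiry time with each token.

```java
import java.util.HashMap;
import java.util.Map;
import java.util.function.LongSupplier;

/** Hypothetical: token value plus expiry (epoch seconds) returned by the backend. */
final class JoinToken {
    final String value;
    final long expiresAtSec;

    JoinToken(String value, long expiresAtSec) {
        this.value = value;
        this.expiresAtSec = expiresAtSec;
    }
}

/** Hypothetical: wraps the call to your own token endpoint. */
interface TokenBackend {
    JoinToken fetch(String meetingNumber);
}

/** Hypothetical: caches one token per meeting and refreshes it before expiry. */
final class JoinTokenProvider {
    // Assumption: refetch when 60 seconds or less of validity remain.
    private static final long REFRESH_MARGIN_SEC = 60;

    private final TokenBackend backend;
    private final LongSupplier nowSec; // injected clock keeps this testable
    private final Map<String, JoinToken> cache = new HashMap<>();

    JoinTokenProvider(TokenBackend backend, LongSupplier nowSec) {
        this.backend = backend;
        this.nowSec = nowSec;
    }

    synchronized String tokenFor(String meetingNumber) {
        JoinToken token = cache.get(meetingNumber);
        boolean stale = token == null
                || token.expiresAtSec - nowSec.getAsLong() <= REFRESH_MARGIN_SEC;
        if (stale) {
            token = backend.fetch(meetingNumber);
            cache.put(meetingNumber, token);
        }
        return token.value;
    }
}
```

Call `tokenFor` off the main thread, since `fetch` would normally do network I/O. The margin reduces the chance that a token expires during a slow join on a weak field connection.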

## Scenario 2: Branded healthcare consult

- Start from the default UI for reliability.
- Phase in a custom UI to restrict in-meeting controls and guide users through the consult workflow.
- Enforce strict runtime-permission and foreground-service handling.
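
One way to enforce the permission rule is to gate the consult on a single check. This is a minimal sketch: `ConsultPermissionGate` is hypothetical, and the permission set is an assumption, so confirm it against the SDK version you ship. The permission strings are standard Android names; `POST_NOTIFICATIONS` is a runtime permission from API level 33.

```java
import java.util.ArrayList;
import java.util.List;
import java.util.function.Predicate;

/** Hypothetical helper: decides what to request and when the call service may start. */
final class ConsultPermissionGate {
    static final String MIC = "android.permission.RECORD_AUDIO";
    static final String CAMERA = "android.permission.CAMERA";
    static final String NOTIFICATIONS = "android.permission.POST_NOTIFICATIONS";

    // Returns true when the given permission is currently granted.
    private final Predicate<String> isGranted;

    ConsultPermissionGate(Predicate<String> isGranted) {
        this.isGranted = isGranted;
    }

    /** Permissions still worth requesting before the consult starts. */
    List<String> toRequest(int apiLevel, boolean video) {
        List<String> wanted = new ArrayList<>();
        wanted.add(MIC); // assumption: audio is always needed
        if (video) {
            wanted.add(CAMERA);
        }
        if (apiLevel >= 33) {
            wanted.add(NOTIFICATIONS);
        }
        wanted.removeIf(isGranted); // drop what is already granted
        return wanted;
    }

    /** Assumption: mic (and camera for video) block the start; notifications do not. */
    boolean canStartCallService(boolean video) {
        return isGranted.test(MIC) && (!video || isGranted.test(CAMERA));
    }
}
```

On a device, `isGranted` can wrap `ContextCompat.checkSelfPermission` and `apiLevel` can come from `Build.VERSION.SDK_INT`. Re-run the check before each service start, because users can revoke permissions between sessions.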

## Scenario 3: Training/coaching session app

- Uses breakout-room and in-meeting chat flows.
- Tracks meeting lifecycle events for attendance and session analytics.
- Handles renamed SDK enums in a migration-safe way so SDK upgrades do not break event handling.
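
The lifecycle and enum points above can be combined by mapping SDK status names onto an app-owned enum and computing attendance from that. This is a minimal sketch: every class and status string here is hypothetical, not an actual Zoom enum value, and it assumes events arrive in order on one thread.

```java
import java.util.ArrayList;
import java.util.HashMap;
import java.util.List;
import java.util.Map;

/** Hypothetical app-owned states that stay stable across SDK upgrades. */
enum SessionState { CONNECTING, IN_MEETING, ENDED, UNKNOWN }

/** Hypothetical tracker: sums time spent in the IN_MEETING state. */
final class AttendanceTracker {
    private static final Map<String, SessionState> BY_NAME = new HashMap<>();
    static {
        // Placeholder names: replace with the values from your SDK versions.
        BY_NAME.put("EXAMPLE_CONNECTING", SessionState.CONNECTING);
        BY_NAME.put("EXAMPLE_JOINED", SessionState.IN_MEETING);     // pre-rename
        BY_NAME.put("EXAMPLE_IN_MEETING", SessionState.IN_MEETING); // post-rename
        BY_NAME.put("EXAMPLE_ENDED", SessionState.ENDED);
    }

    private final List<String> unmapped = new ArrayList<>();
    private long joinedAtMs = -1; // -1 means not currently in the meeting
    private long totalMs = 0;

    void onSdkStatus(String sdkName, long nowMs) {
        SessionState state = BY_NAME.getOrDefault(sdkName, SessionState.UNKNOWN);
        if (state == SessionState.UNKNOWN) {
            unmapped.add(sdkName); // record the name, leave the timer untouched
        } else if (state == SessionState.IN_MEETING) {
            if (joinedAtMs < 0) {
                joinedAtMs = nowMs; // open an interval, ignoring repeats
            }
        } else if (joinedAtMs >= 0) {
            totalMs += nowMs - joinedAtMs; // close the open interval
            joinedAtMs = -1;
        }
    }

    /** Total time across closed intervals only. */
    long attendedMs() {
        return totalMs;
    }

    List<String> unmappedNames() {
        return new ArrayList<>(unmapped);
    }
}
```

Passing the SDK enum's `name()` keeps the mapping compiling after a rename, at the cost of compile-time checks. Report `unmappedNames()` to analytics so a missed rename shows up after an upgrade.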
