# Android Common Issues

## 1. Init succeeds, join fails immediately

- Verify that the signature has not expired and carries the correct role.
- Confirm the meeting number and passcode match the meeting's values exactly.
- Confirm the auth path matches the entry path (join as attendee vs start as host).
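
A debug-time preflight check can catch the signature problems above before you attempt a join. This is a minimal sketch, assuming the signature is a JWT with a numeric `exp` claim (epoch seconds) and an optional numeric `role` claim. The `role` claim name and the `SignaturePreflight` helper are assumptions for illustration, not SDK APIs.

```java
import java.nio.charset.StandardCharsets;
import java.util.ArrayList;
import java.util.Base64;
import java.util.List;
import java.util.OptionalLong;
import java.util.regex.Matcher;
import java.util.regex.Pattern;

/** Hypothetical debug helper: reads JWT claims but does NOT verify the signature. */
final class SignaturePreflight {

    /** Returns a list of problems; an empty list means none were found. */
    static List<String> check(String jwt, long nowEpochSeconds, long expectedRole) {
        List<String> problems = new ArrayList<>();
        String[] parts = jwt.split("\\.");
        if (parts.length != 3) {
            problems.add("not a three-part JWT");
            return problems;
        }

        String payload;
        try {
            // JWT segments are base64url encoded; the payload is the middle one.
            payload = new String(Base64.getUrlDecoder().decode(parts[1]), StandardCharsets.UTF_8);
        } catch (IllegalArgumentException e) {
            problems.add("payload is not base64url");
            return problems;
        }

        OptionalLong exp = numericClaim(payload, "exp");
        if (!exp.isPresent()) {
            problems.add("missing exp");
        } else if (exp.getAsLong() <= nowEpochSeconds) {
            problems.add("expired");
        }

        // Assumption: the claim is named "role"; it is only compared when present.
        OptionalLong role = numericClaim(payload, "role");
        if (role.isPresent() && role.getAsLong() != expectedRole) {
            problems.add("role mismatch");
        }
        return problems;
    }

    /** Extracts an unsigned integer claim from a flat JSON payload. */
    private static OptionalLong numericClaim(String json, String name) {
        Pattern p = Pattern.compile("\"" + Pattern.quote(name) + "\"\\s*:\\s*(\\d+)");
        Matcher m = p.matcher(json);
        return m.find() ? OptionalLong.of(Long.parseLong(m.group(1))) : OptionalLong.empty();
    }
}
```

Passing the current time in as a parameter, for example `System.currentTimeMillis() / 1000`, keeps the check testable and makes it easy to rule out a wrong device clock.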

## 2. Works in sample, fails in app

- Compare your app's manifest permissions and ProGuard/R8 rules against the sample's.
- Compare the two Gradle dependency graphs for conflicting dependencies.
- Confirm which component owns the SDK lifecycle and how Activity recreation is handled.
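
The permission comparison is easy to automate. This is a minimal sketch, assuming you can load both manifests as strings and that permissions are declared with `<uses-permission>`; `ManifestDiff` is a hypothetical helper name.

```java
import java.io.StringReader;
import java.util.Set;
import java.util.TreeSet;
import javax.xml.parsers.DocumentBuilderFactory;
import org.w3c.dom.Document;
import org.w3c.dom.Element;
import org.w3c.dom.NodeList;
import org.xml.sax.InputSource;

/** Hypothetical helper: finds permissions the sample declares but the app does not. */
final class ManifestDiff {
    private static final String ANDROID_NS = "http://schemas.android.com/apk/res/android";

    static Set<String> missingPermissions(String sampleXml, String appXml) {
        Set<String> missing = permissions(sampleXml);
        missing.removeAll(permissions(appXml));
        return missing;
    }

    /** Collects the android:name value of every uses-permission element, sorted. */
    private static Set<String> permissions(String xml) {
        try {
            DocumentBuilderFactory factory = DocumentBuilderFactory.newInstance();
            factory.setNamespaceAware(true); // needed to resolve the android: prefix
            Document doc = factory.newDocumentBuilder()
                    .parse(new InputSource(new StringReader(xml)));

            Set<String> names = new TreeSet<>();
            NodeList nodes = doc.getElementsByTagName("uses-permission");
            for (int i = 0; i < nodes.getLength(); i++) {
                names.add(((Element) nodes.item(i)).getAttributeNS(ANDROID_NS, "name"));
            }
            return names;
        } catch (Exception e) {
            throw new IllegalArgumentException("could not parse manifest", e);
        }
    }
}
```

Feed it the merged manifests rather than the source ones, since libraries can contribute permissions at build time. For the dependency graphs, diff the output of `./gradlew :app:dependencies` from both projects (assuming the module is named `app`).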

## 3. Custom UI instability

- Confirm the same flow works in the default UI first.
- Re-check that event listeners are registered before any rendering operation starts.
- Guard against user stream references that are null or arrive late.
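
One way to tolerate null or late streams is to defer rendering until the stream actually exists. This is a minimal sketch, assuming all calls happen on one thread (for example the main thread) and users are keyed by a `long` ID. `StreamBinder` and its methods are hypothetical names, to be called from whichever SDK callbacks report stream changes.

```java
import java.util.HashMap;
import java.util.Map;
import java.util.function.Consumer;

/** Hypothetical helper: not thread-safe, assumes single-threaded use. */
final class StreamBinder<S> {
    private final Map<Long, S> streams = new HashMap<>();
    private final Map<Long, Consumer<S>> pending = new HashMap<>();

    /** Renders now if the stream is known, otherwise keeps the latest request for later. */
    void render(long userId, Consumer<S> renderer) {
        S stream = streams.get(userId);
        if (stream != null) {
            renderer.accept(stream);
        } else {
            pending.put(userId, renderer);
        }
    }

    /** Records the stream and runs the deferred render request, if there is one. */
    void onStreamAvailable(long userId, S stream) {
        if (stream == null) {
            return; // ignore null references and keep waiting
        }
        streams.put(userId, stream);
        Consumer<S> renderer = pending.remove(userId);
        if (renderer != null) {
            renderer.accept(stream);
        }
    }

    /** Drops the stream and any deferred request so nothing renders a stale reference. */
    void onStreamGone(long userId) {
        streams.remove(userId);
        pending.remove(userId);
    }
}
```

With this shape, the UI can request a render before or after the stream event arrives and get the same result, as long as the listeners feeding `onStreamAvailable` were registered in time to see the event.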

## 4. Version drift breakage

- Rebuild against a pinned SDK version.
- Check the API reference map for renamed interfaces.
- Re-test the breakout, raw data, and advanced feature modules after each upgrade.
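
A small check can flag dependency declarations that are not pinned. This is a minimal sketch, assuming the SDK is declared as a `group:name:version` Gradle coordinate; `VersionPin` is a hypothetical helper, and the coordinates in the note below are placeholders rather than the SDK's real ones.

```java
/** Hypothetical helper: flags Gradle coordinates whose resolved version can drift. */
final class VersionPin {

    static boolean isPinned(String coordinate) {
        String[] parts = coordinate.split(":");
        if (parts.length < 3 || parts[2].isEmpty()) {
            return false; // no version declared
        }
        // Drop an artifact extension such as "@aar".
        String version = parts[2].split("@", -1)[0];

        boolean prefixRange = version.endsWith("+");          // e.g. 1.2.+
        boolean latest = version.startsWith("latest.");       // e.g. latest.release
        boolean changing = version.endsWith("-SNAPSHOT");     // contents can change
        // Any bracket syntax is conservatively treated as a range, e.g. [1.0,2.0)
        boolean bracketRange = version.matches("^[\\[\\](].*");

        return !version.isEmpty() && !(prefixRange || latest || changing || bracketRange);
    }
}
```

For example, `com.example:meeting-sdk:1.2.3` counts as pinned, while `com.example:meeting-sdk:1.2.+` does not.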
