# Meeting SDK Electron 5-Minute Preflight Runbook

Run these checks before starting deep debugging.

## Skill Doc Standard Note

- Skill entrypoint is `SKILL.md`.
- This runbook is an operational convention (recommended), not a required skill file.
- SDK/API names can change between versions; validate current names against the official docs and `raw-docs/` before release.

## 1) Confirm Integration Surface

- Confirm the app embeds the Meeting SDK in Electron, rather than only opening a REST-provided `join_url`.
- Start with the default/full UI; move to a custom UI only after join/start is stable.
- Wrapper platforms (Web/React Native/Electron) require extra runtime and bridge checks.
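
The runtime and bridge checks can be sketched as two small functions. This is a minimal sketch: `checkRuntime`, `missingBridgeMethods`, and the `SupportMatrix` shape are hypothetical, and the supported versions and bridge method names are assumptions to fill in from the SDK release notes and your own preload script.

```typescript
// Subset of the `process` object that the runtime check reads.
interface RuntimeInfo {
  versions: Record<string, string | undefined>;
  platform: string;
  arch: string;
}

// Hypothetical shape; fill in values from the SDK release notes.
interface SupportMatrix {
  electronMajors: number[];
  targets: string[]; // "<platform>-<arch>" pairs
}

// Returns a list of problems; an empty list means the runtime looks supported.
function checkRuntime(rt: RuntimeInfo, supported: SupportMatrix): string[] {
  const problems: string[] = [];
  const electron = rt.versions.electron;
  if (electron === undefined) {
    problems.push("not running inside Electron");
  } else if (!supported.electronMajors.includes(parseInt(electron, 10))) {
    problems.push(`unsupported Electron version ${electron}`);
  }
  const target = `${rt.platform}-${rt.arch}`;
  if (!supported.targets.includes(target)) {
    problems.push(`unsupported target ${target}`);
  }
  return problems;
}

// Returns the required method names that the bridge object does not expose.
// Assumption: `required` lists the methods your own preload script exposes.
function missingBridgeMethods(
  bridge: Record<string, unknown> | undefined,
  required: string[],
): string[] {
  return required.filter((name) => typeof bridge?.[name] !== "function");
}
```

Call `checkRuntime(process, matrix)` in the main process and `missingBridgeMethods` in the renderer, before any SDK call.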

## 2) Confirm Required Credentials

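- Meeting SDK app credentials (Client ID/Secret); keep the secret on the backend, since anything shipped in the Electron bundle can be extracted.
- Backend-generated Meeting SDK signature/JWT.
- Meeting identifiers (`meetingNumber`, password), plus a ZAK (Zoom Access Key) token when starting a meeting as host.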
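
A backend signing step might look like the sketch below, which builds an HS256 JWT with Node's built-in `crypto` module. `signSdkJwt` is hypothetical, and the claim names (`appKey`, `iat`, `exp`, `tokenExp`), the two-hour lifetime, and the 30-second backdate are assumptions; verify the required claims and lifetime limits against the current auth docs.

```typescript
import { Buffer } from "node:buffer";
import { createHmac } from "node:crypto";

// Encodes one JWT segment as base64url JSON.
function base64UrlJson(value: object): string {
  return Buffer.from(JSON.stringify(value)).toString("base64url");
}

// Hypothetical backend helper; runs server-side so the secret never ships.
function signSdkJwt(
  clientId: string,
  clientSecret: string,
  nowSec: number,
  ttlSec = 7200, // assumption: check the allowed lifetime range
): string {
  const iat = nowSec - 30; // backdate slightly to tolerate small clock skew
  const exp = iat + ttlSec;
  const header = base64UrlJson({ alg: "HS256", typ: "JWT" });
  // Assumption: claim names may differ by SDK version and platform.
  const payload = base64UrlJson({ appKey: clientId, iat, exp, tokenExp: exp });
  const signingInput = `${header}.${payload}`;
  const signature = createHmac("sha256", clientSecret)
    .update(signingInput)
    .digest("base64url");
  return `${signingInput}.${signature}`;
}
```

Pass `Math.floor(Date.now() / 1000)` as `nowSec`; JWT time claims are in seconds, and passing milliseconds is an easy mistake to make.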

## 3) Confirm Lifecycle Order

1. Initialize the SDK and register event handlers.
2. Authenticate the SDK with the backend-generated signature/JWT.
3. Join or start the meeting/webinar with role-appropriate credentials.
4. Handle in-meeting events and network/media state updates.
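
One way to enforce this order is a small state machine that rejects out-of-order steps. This is a minimal sketch; the `LifecycleGuard` class and phase names are hypothetical and are not SDK APIs.

```typescript
// Hypothetical phase names that mirror the lifecycle steps.
type Phase = "idle" | "initialized" | "authenticated" | "inMeeting";

// Allowed transitions.
const ALLOWED: Record<Phase, Phase[]> = {
  idle: ["initialized"],
  initialized: ["authenticated"],
  authenticated: ["inMeeting"],
  inMeeting: [],
};

class LifecycleGuard {
  private phase: Phase = "idle";

  current(): Phase {
    return this.phase;
  }

  // Throws and keeps the current phase if the transition is out of order.
  advance(to: Phase): void {
    if (!ALLOWED[this.phase].includes(to)) {
      throw new Error(`invalid transition: ${this.phase} -> ${to}`);
    }
    this.phase = to;
  }
}
```

Call `advance` from the SDK's success callbacks rather than right after issuing each request, and check `current()` before join/start so an attempt made while auth is still pending is caught.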

## 4) Confirm Event/State Handling

- Correlate meeting/session state changes with participant identity and role.
- Handle reconnect and waiting-room transitions explicitly.
- Keep callback/promise/event handlers idempotent so a repeated event does not trigger a duplicate action.
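
These three rules can be combined in one handler that tracks the last known state per participant. This is a sketch under the assumption that raw SDK callbacks are first normalized into the `StateEvent` shape; the field names, state names, and transition labels are all hypothetical.

```typescript
// Hypothetical normalized states; map real SDK statuses onto these.
type SessionState = "connecting" | "waitingRoom" | "inMeeting" | "reconnecting" | "ended";

interface StateEvent {
  meetingNumber: string;
  userId: string;
  role: "host" | "attendee";
  state: SessionState;
}

// Names the transition so reconnects and admissions are handled explicitly.
function classify(prev: StateEvent | undefined, next: StateEvent): string {
  if (prev?.state === next.state) return "roleChanged";
  if (next.state !== "inMeeting") return next.state;
  if (prev?.state === "waitingRoom") return "admitted";
  if (prev?.state === "reconnecting") return "reconnected";
  return "joined";
}

// Returns a handler that ignores repeats of the same state and role.
function createStateHandler(
  onTransition: (label: string, event: StateEvent) => void,
): (event: StateEvent) => boolean {
  const last = new Map<string, StateEvent>();
  return (event) => {
    const key = `${event.meetingNumber}:${event.userId}`;
    const prev = last.get(key);
    if (prev?.state === event.state && prev.role === event.role) {
      return false; // duplicate event, nothing to do
    }
    last.set(key, event);
    onTransition(classify(prev, event), event);
    return true;
  };
}
```

Distinguishing `reconnected` from `joined` lets first-join side effects run only once.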

## 5) Confirm Cleanup + Upgrade Posture

- Leave the meeting, then release SDK resources.
- Remove listeners/subscriptions during component/app teardown.
- Re-check the quarterly minimum-version enforcement windows before shipping a release update.
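
Cleanup order is easier to keep correct if each setup step registers its own undo step. The sketch below is a generic teardown stack; `Teardown` is hypothetical and assumes synchronous steps.

```typescript
// Hypothetical helper; not part of the SDK.
class Teardown {
  private steps: Array<() => void> = [];

  // Register the undo step right after the matching setup step succeeds.
  add(step: () => void): void {
    this.steps.push(step);
  }

  // Runs steps in reverse order and collects errors so that one failure
  // does not skip the remaining steps. Steps are removed as they run,
  // so a second call does nothing.
  run(): unknown[] {
    const errors: unknown[] = [];
    let step: (() => void) | undefined;
    while ((step = this.steps.pop()) !== undefined) {
      try {
        step();
      } catch (err) {
        errors.push(err);
      }
    }
    return errors;
  }
}
```

Registering "release SDK" after init, "remove listeners" after handler registration, and "leave meeting" after join makes `run()` leave first and release last. If leaving completes asynchronously in your SDK version, wait for that confirmation before removing listeners.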

## 6) Quick Probes

- Init/auth succeeds before join/start attempt.
- Join/start flow completes once on target platform without stale state.
- Core media controls (audio/video/share) respond to expected events.
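
These probes can be checked against an event log recorded during one test run. This is a minimal sketch; `runProbes` and the event names are hypothetical labels your app would record, not SDK event names.

```typescript
// Hypothetical labels recorded by the app, in order, during a test run.
type ProbeEvent =
  | "init:ok"
  | "auth:ok"
  | "join:attempt"
  | "join:ok"
  | "audio:changed"
  | "video:changed"
  | "share:changed";

// Returns the failed probes; an empty list means all probes passed.
function runProbes(log: ProbeEvent[]): string[] {
  const failures: string[] = [];
  const init = log.indexOf("init:ok");
  const auth = log.indexOf("auth:ok");
  const attempt = log.indexOf("join:attempt");

  // Probe 1: init, then auth, then the first join/start attempt.
  if (!(init >= 0 && init < auth && auth < attempt)) {
    failures.push("init/auth did not succeed before join/start");
  }

  // Probe 2: exactly one successful join/start.
  const joins = log.filter((e) => e === "join:ok").length;
  if (joins !== 1) {
    failures.push(`join/start completed ${joins} times`);
  }

  // Probe 3: each media control produced an event after joining.
  const joinedAt = log.indexOf("join:ok");
  const afterJoin = joinedAt >= 0 ? log.slice(joinedAt + 1) : [];
  const media: ProbeEvent[] = ["audio:changed", "video:changed", "share:changed"];
  for (const event of media) {
    if (!afterJoin.includes(event)) failures.push(`missing ${event}`);
  }
  return failures;
}
```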

## 7) Fast Decision Tree

- 401/signature errors -> check backend signature claims, clock skew, and mismatched app credentials.
- UI loads but cannot join -> check for a wrong role, ZAK, or password field, or invalid meeting data.
- Duplicate or missing events -> check for listeners attached multiple times or detached too early.
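
For the 401/signature branch, decoding the token's claims can narrow the cause quickly. This sketch inspects claims only and does not verify the signature; `diagnoseJwt` is hypothetical, and the `appKey` claim name is an assumption to confirm against your signing code.

```typescript
import { Buffer } from "node:buffer";

interface Claims {
  appKey?: string; // assumption: claim that carries the Client ID
  iat?: number;
  exp?: number;
}

// Hypothetical diagnostic; reads claims without verifying the signature.
function diagnoseJwt(token: string, clientId: string, nowSec: number): string[] {
  const parts = token.split(".");
  if (parts.length !== 3) return ["malformed token: expected three segments"];

  let claims: Claims;
  try {
    claims = JSON.parse(Buffer.from(parts[1], "base64url").toString("utf8")) ?? {};
  } catch {
    return ["malformed token: payload is not JSON"];
  }

  const findings: string[] = [];
  if (claims.appKey !== clientId) {
    findings.push("claims: Client ID mismatch");
  }
  if (typeof claims.iat !== "number" || typeof claims.exp !== "number") {
    findings.push("claims: iat/exp missing or not numeric");
  } else {
    // A future iat suggests clock skew or milliseconds used instead of seconds.
    if (claims.iat > nowSec) findings.push("time: iat is in the future");
    if (claims.exp <= nowSec) findings.push("time: token expired");
  }
  return findings;
}
```

If this returns no findings and auth still fails, the Client Secret used for signing is the next thing to compare.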

## 8) Source Checkpoints

### Official docs

- https://developers.zoom.us/docs/meeting-sdk/electron/

### Raw docs in repo

- `raw-docs/developers.zoom.us/docs/meeting-sdk/electron/`
- `raw-docs/marketplacefront.zoom.us/sdk/meeting-sdk/electron/`
