---
name: zoom-meeting-sdk-electron
description: |
  Zoom Meeting SDK for Electron desktop applications. Use when embedding Zoom meetings in an Electron app
  with the Node addon wrapper, JWT auth, join/start flows, settings controllers, and raw data integration.
user-invocable: false
triggers:
  - electron meeting sdk
  - zoom meeting sdk electron
  - embed zoom in electron
  - electron zoom bot
  - zoom node addon
  - zoom raw data electron
---

# Zoom Meeting SDK (Electron)

Use this skill when building Electron desktop apps that embed Zoom Meeting SDK capabilities through the Electron wrapper.

## Start Here

1. **[Lifecycle Workflow](concepts/lifecycle-workflow.md)** - init -> auth -> join/start -> in-meeting -> cleanup
2. **[SDK Architecture Pattern](concepts/sdk-architecture-pattern.md)** - service/controller/event model in Electron
3. **[Setup Guide](examples/setup-guide.md)** - dependency and build expectations
4. **[Authentication Pattern](examples/authentication-pattern.md)** - SDK JWT generation and auth callbacks
5. **[Join Meeting Pattern](examples/join-meeting-pattern.md)** - start/join meeting execution flow
6. **[SKILL.md](SKILL.md)** - full navigation
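
The lifecycle order in step 1 (init -> auth -> join/start -> in-meeting -> cleanup) can be sketched as a small state guard. This is a minimal illustration, not part of the Zoom wrapper: `MeetingLifecycle`, `TRANSITIONS`, the `idle` state, and the rule that cleanup is reachable from any stage after init are all assumptions made for this example.

```javascript
// Hypothetical helper (not a Zoom SDK API): allowed next stages for each stage.
// Assumption: "idle" is the starting state, and cleanup is allowed after any
// later stage so that a failed auth or join can still release resources.
const TRANSITIONS = {
  idle: ["init"],
  init: ["auth", "cleanup"],
  auth: ["join", "start", "cleanup"],
  join: ["in-meeting", "cleanup"],
  start: ["in-meeting", "cleanup"],
  "in-meeting": ["cleanup"],
  cleanup: [],
};

class MeetingLifecycle {
  constructor() {
    this.state = "idle";
  }

  // Move to the next stage, or throw (leaving the state unchanged) if the
  // requested stage is out of order.
  advance(next) {
    if (!TRANSITIONS[this.state].includes(next)) {
      throw new Error(`Invalid transition: ${this.state} -> ${next}`);
    }
    this.state = next;
    return this.state;
  }
}

// Walk the participant path from init through cleanup.
const lifecycle = new MeetingLifecycle();
for (const stage of ["init", "auth", "join", "in-meeting", "cleanup"]) {
  lifecycle.advance(stage);
}
```

Calling `advance` from the matching success callbacks is one way to surface ordering mistakes, such as joining before auth has completed, as explicit errors.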

## Core Notes

- The Electron wrapper is built on the native Meeting SDK and reaches it through Node addon bridges.
- Keep the SDK key and secret server-side; generate the SDK JWT on the backend.
- Feature support differs by platform and SDK version; check the module docs before implementing a feature.
- Raw data and IPC patterns require explicit security hardening in production.
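
To illustrate the note on keeping the key and secret server-side, here is a minimal sketch of backend JWT signing with Node's built-in `crypto` module. The function names are illustrative. It uses the HS256 algorithm, the claim names (`sdkKey`, `mn`, `role`, `iat`, `exp`, `tokenExp`), an `iat` set 30 seconds in the past, and a two-hour lifetime; confirm them against the Meeting SDK auth docs for your SDK version.

```javascript
// Backend only: the secret must never ship inside the Electron app.
const crypto = require("node:crypto");

// Serialize an object to JSON and encode it as a base64url JWT segment.
function encodeSegment(value) {
  return Buffer.from(JSON.stringify(value)).toString("base64url");
}

// Hypothetical helper. HS256 signing, the claim names below,
// a 30 s backdate on iat, and a 2 h lifetime.
function createSdkJwt(
  sdkKey,
  sdkSecret,
  meetingNumber,
  role, // 0 = participant, 1 = host
  nowSeconds = Math.floor(Date.now() / 1000),
  ttlSeconds = 2 * 60 * 60
) {
  const iat = nowSeconds - 30;
  const exp = iat + ttlSeconds;
  const header = { alg: "HS256", typ: "JWT" };
  const payload = { sdkKey, mn: meetingNumber, role, iat, exp, tokenExp: exp };

  // The signature covers "<header>.<payload>" using HMAC-SHA256.
  const signingInput = `${encodeSegment(header)}.${encodeSegment(payload)}`;
  const signature = crypto
    .createHmac("sha256", sdkSecret)
    .update(signingInput)
    .digest("base64url");

  return `${signingInput}.${signature}`;
}
```

With this split, the Electron app would request a token from an authenticated backend endpoint and pass only that short-lived token to the auth step.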

## References

- [Electron API Reference Index](references/electron-reference.md)
- [Module Map](references/module-map.md)
- [Deprecated and Contradictions](troubleshooting/deprecated-and-contradictions.md)

## Related Skills

- [zoom-meeting-sdk](../SKILL.md)
- [zoom-oauth](../../oauth/SKILL.md)
- [zoom-general](../../general/SKILL.md)


# Zoom Meeting SDK Electron - Documentation Index

## Concepts

- [Lifecycle Workflow](concepts/lifecycle-workflow.md)
- [SDK Architecture Pattern](concepts/sdk-architecture-pattern.md)
- [High-Level Scenarios](concepts/high-level-scenarios.md)

## Examples

- [Setup Guide](examples/setup-guide.md)
- [Authentication Pattern](examples/authentication-pattern.md)
- [Join Meeting Pattern](examples/join-meeting-pattern.md)
- [Raw Data Pattern](examples/raw-data-pattern.md)

## References

- [Electron API Reference](references/electron-reference.md)
- [Module Map](references/module-map.md)

## Troubleshooting

- [Common Issues](troubleshooting/common-issues.md)
- [Version Drift](troubleshooting/version-drift.md)
- [Deprecated and Contradictions](troubleshooting/deprecated-and-contradictions.md)

## Operations

- [RUNBOOK.md](RUNBOOK.md) - 5-minute preflight and debugging checklist.
