# High-Level Scenarios

## 1. Desktop internal meeting client

- The user signs in to your app.
- Your backend mints the SDK JWT.
- The Electron app embeds the join and start flows for scheduled meetings.
- SDK controllers handle mute, video, chat, and share.
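
The backend step can be sketched as a plain HS256 JWT signer, so the signing secret never ships inside the Electron app. The claim names (`appKey`, `iat`, `exp`, `tokenExp`), the 30-second backdate, and the two-hour lifetime are assumptions to check against the current Meeting SDK auth docs; `mintSdkJwt` is a hypothetical helper.

```javascript
const { createHmac } = require("node:crypto");

// Serialize a value as JSON and encode it as unpadded base64url.
const encodePart = (value) =>
  Buffer.from(JSON.stringify(value)).toString("base64url");

// Hypothetical helper: run on the backend only, after the user has signed in.
function mintSdkJwt(clientId, clientSecret, nowSec = Math.floor(Date.now() / 1000)) {
  const iat = nowSec - 30; // assumption: backdate slightly to tolerate clock skew
  const exp = iat + 2 * 60 * 60; // assumption: two-hour lifetime
  const header = { alg: "HS256", typ: "JWT" };
  // Assumed claim names; verify against the SDK auth documentation.
  const payload = { appKey: clientId, iat, exp, tokenExp: exp };

  const signingInput = `${encodePart(header)}.${encodePart(payload)}`;
  const signature = createHmac("sha256", clientSecret)
    .update(signingInput)
    .digest("base64url");
  return `${signingInput}.${signature}`;
}
```

The Electron app would fetch this token from an authenticated endpoint and use it for SDK authentication before joining or starting a meeting.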

## 2. Compliance-focused recorder assistant

- Operator accounts join through a controlled flow.
- Recording and raw data modules capture meeting artifacts.
- Captured artifacts move to an internal compliance pipeline.
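
A minimal sketch of the operator gate and the hand-off, assuming the controlled flow is an allowlist and each artifact is already available as a `Buffer`. The account IDs, helper names, record fields, and the SHA-256 integrity digest are illustrative choices, not SDK features.

```javascript
const { createHash } = require("node:crypto");

// Hypothetical allowlist; a real app would likely load this from its backend.
const OPERATORS = new Set(["operator-1", "operator-2"]);

// Hypothetical helper: call before starting the join flow.
function requireOperator(accountId) {
  if (!OPERATORS.has(accountId)) {
    throw new Error(`Account ${accountId} is not an operator`);
  }
}

// Hypothetical helper: describe one captured artifact for the pipeline.
function toComplianceRecord(accountId, meetingId, name, bytes) {
  requireOperator(accountId);
  return {
    meetingId,
    capturedBy: accountId,
    name,
    sizeBytes: bytes.length,
    // Lets the pipeline detect corruption between capture and storage.
    sha256: createHash("sha256").update(bytes).digest("hex"),
  };
}
```

A client-side check is easy to bypass, so the same allowlist would normally be enforced on the backend as well.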

## 3. Support operations dashboard

- Agents join support sessions from the desktop app.
- Participant, chat, and share modules drive assistance workflows.
- Automated waiting room and host controls handle the support queue.
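
One way to model the queue handling is first-in, first-out admission limited by the number of free agents. This is a sketch under that assumption: `SupportQueue`, its method names, and the `admit` callback are hypothetical, and `admit` stands in for whichever SDK call admits a user from the waiting room.

```javascript
// Hypothetical FIFO queue; wire its methods to the SDK's waiting room events.
class SupportQueue {
  constructor(freeAgents, admit) {
    this.freeAgents = freeAgents;
    this.admit = admit; // assumed wrapper around the SDK admit call
    this.waiting = [];
  }

  onEnterWaitingRoom(userId) {
    if (!this.waiting.includes(userId)) this.waiting.push(userId);
    this.drain();
  }

  // Drop users who give up before being admitted.
  onLeaveWaitingRoom(userId) {
    this.waiting = this.waiting.filter((id) => id !== userId);
  }

  onSessionEnded() {
    this.freeAgents += 1;
    this.drain();
  }

  // Admit the longest-waiting users while agents are available.
  drain() {
    while (this.freeAgents > 0 && this.waiting.length > 0) {
      this.freeAgents -= 1;
      this.admit(this.waiting.shift());
    }
  }
}
```

Injecting `admit` keeps the queue policy testable without a live meeting.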

## 4. AI-assisted desktop meeting copilot

- The app joins the meeting through the Electron SDK.
- Raw data or AI-related modules feed local or remote AI services.
- A side panel shows the live summary and extracted action items.
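
A minimal sketch of the feed-to-panel loop, assuming an upstream step has already turned meeting audio into `{ speaker, text }` lines. A keyword regex is swapped in for the AI service, summarization is left out, and all names (`extractActions`, `createCopilot`, `batchSize`, `analyze`, `render`) are hypothetical.

```javascript
// Stand-in for the AI service: a simple keyword heuristic, not a model.
function extractActions(lines) {
  const pattern = /\b(?:I will|I'll|action item:?)\s+(.+)/i;
  return lines.flatMap(({ speaker, text }) => {
    const match = pattern.exec(text);
    return match ? [{ owner: speaker, task: match[1] }] : [];
  });
}

// Hypothetical helper: batch transcript lines, analyze them, update the panel.
function createCopilot({ batchSize, analyze, render }) {
  let buffer = [];
  const actions = [];

  function flush() {
    if (buffer.length === 0) return;
    actions.push(...analyze(buffer));
    buffer = [];
    render([...actions]); // pass a copy of all actions found so far
  }

  return {
    onTranscriptLine(line) {
      buffer.push(line);
      if (buffer.length >= batchSize) flush();
    },
    flush, // call when the meeting ends to process the remainder
  };
}
```

Batching trades a little latency for fewer service calls. A real `analyze` would likely be asynchronous, and `render` would typically forward results to the side panel over Electron IPC.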
