# Lifecycle Workflow

Recommended runtime sequence for Electron Meeting SDK integrations:

1. Initialize the SDK wrapper (`zoom_sdk`-level init).
2. Authenticate with the SDK JWT through the auth service.
3. Configure meeting parameters and settings controllers.
4. Join or start the meeting through the meeting service.
5. Bind meeting controllers and events (audio, video, participants, chat, share).
6. Optionally enable raw data and advanced modules.
7. Leave the meeting and release SDK resources.
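
One way to enforce this order in app code is a small transition table. This is a minimal sketch, not part of the SDK: the phase names, `NEXT`, and `advance` are hypothetical, and it assumes release is allowed from any phase after init so that a failed auth or join can still clean up.

```typescript
// Hypothetical phase names: "idle" plus one per numbered step. Not SDK identifiers.
type Phase =
  | "idle"
  | "initialized" // step 1
  | "authenticated" // step 2
  | "configured" // step 3
  | "inMeeting" // step 4
  | "bound" // step 5
  | "extended" // step 6 (optional)
  | "released"; // step 7

// Allowed next phases. Assumption: "released" is reachable from any phase after init.
const NEXT: Record<Phase, readonly Phase[]> = {
  idle: ["initialized"],
  initialized: ["authenticated", "released"],
  authenticated: ["configured", "released"],
  configured: ["inMeeting", "released"],
  inMeeting: ["bound", "released"],
  bound: ["extended", "released"], // step 6 can be skipped
  extended: ["released"],
  released: [],
};

// Returns the new phase, or throws if the step is out of order.
function advance(from: Phase, to: Phase): Phase {
  if (!NEXT[from].includes(to)) {
    throw new Error(`Invalid lifecycle transition: ${from} -> ${to}`);
  }
  return to;
}
```

Calling `advance` before each step turns an out-of-order call, such as joining before auth, into an immediate error in app code.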

## Sequence Diagram

```text
Electron App
  -> initSDK
  -> authWithJwt
  -> create/get meeting service
  -> configure meeting parameters/settings
  -> joinMeeting/startMeeting
  -> subscribe callbacks
  -> apply controller actions
  -> leaveMeeting
  -> cleanup
```
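
The join path of this sequence, including the settings step from the numbered list, can be sketched as one async function. The names `initSDK`, `authWithJwt`, `joinMeeting`, `leaveMeeting`, and `cleanup` follow the diagram labels. The interfaces, the Promise-based signatures, `getMeetingService`, `applySettings`, `subscribeCallbacks`, and `runMeeting` are assumptions standing in for an app-level adapter around the real SDK calls.

```typescript
// Hypothetical adapter interfaces; signatures are assumptions, not the SDK API.
interface MeetingService {
  joinMeeting(): Promise<void>;
  subscribeCallbacks(): void;
  leaveMeeting(): Promise<void>;
}

interface SdkAdapter {
  initSDK(): Promise<void>;
  authWithJwt(jwt: string): Promise<void>;
  getMeetingService(): MeetingService;
  applySettings(): Promise<void>;
  cleanup(): Promise<void>;
}

async function runMeeting(
  sdk: SdkAdapter,
  jwt: string,
  controllerActions: (meeting: MeetingService) => Promise<void>,
): Promise<void> {
  await sdk.initSDK();
  try {
    await sdk.authWithJwt(jwt);
    const meeting = sdk.getMeetingService();
    await sdk.applySettings(); // settings go in before join
    await meeting.joinMeeting();
    try {
      meeting.subscribeCallbacks();
      await controllerActions(meeting); // expected to resolve when the app is ready to leave
    } finally {
      await meeting.leaveMeeting(); // runs only if join succeeded
    }
  } finally {
    await sdk.cleanup(); // runs whenever init succeeded, even if a later step threw
  }
}
```

The nested `finally` blocks pair each acquire step with its release, so an auth failure skips `leaveMeeting` but still reaches `cleanup`.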

## Why This Order Matters

- Controller operations issued before auth or join succeeds usually fail or have no effect.
- Settings should be applied before joining the meeting where possible.
- Cleanup prevents stale state and callback leaks on app relaunch.
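
The first and last points can be handled with a small app-level helper that gates controller calls on a successful join and tracks every subscription for teardown. This is a minimal sketch: `MeetingSession` and its methods are hypothetical, and it assumes the app can wrap each callback registration in a function that undoes it.

```typescript
// Assumption: each callback registration can be undone by a function like this.
type Unsubscribe = () => void;

// Hypothetical helper, not an SDK class.
class MeetingSession {
  private joined = false;
  private disposers: Unsubscribe[] = [];

  // Call once the app has confirmed that the join succeeded.
  markJoined(): void {
    this.joined = true;
  }

  // Throws instead of letting an early controller call have no effect.
  runControllerAction<T>(action: () => T): T {
    if (!this.joined) {
      throw new Error("Controller action attempted before join");
    }
    return action();
  }

  // Records how to undo one callback registration.
  track(unsubscribe: Unsubscribe): void {
    this.disposers.push(unsubscribe);
  }

  // Resets state and unsubscribes in reverse order, returning any errors thrown.
  cleanup(): unknown[] {
    this.joined = false;
    const errors: unknown[] = [];
    // splice(0) empties the list, so a second cleanup() call has nothing to run.
    for (const dispose of this.disposers.splice(0).reverse()) {
      try {
        dispose();
      } catch (error) {
        errors.push(error); // keep going so one failure does not skip the rest
      }
    }
    return errors;
  }
}
```

Because `cleanup` is safe to call twice, it can run both after leaving a meeting and during app shutdown.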
