# SDK Architecture Pattern

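The Electron wrapper follows a service + controller + event callback model: services expose feature controllers, and results are reported through registered event callbacks.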

## Core layers

- `zoom_sdk` bootstrap/auth wrappers.
- Meeting service facade.
- Feature controllers (audio, video, participants, recording, share, chat, etc.).
- Settings service/controllers.
- Optional modules (raw data, webinar, AI companion, whiteboard, Q&A/polling).
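
One way to model these layers in app code is sketched below. Every name (`SdkBootstrap`, `MeetingFacade`, `muteSelf`, and so on) is a hypothetical stand-in, not a Zoom SDK API. The sketch also assumes that `0` means success and that services are only available after auth.

```typescript
// Hypothetical names throughout; none of these are Zoom SDK APIs.
type ReturnCode = number; // Assumption: 0 means success.

// Feature controller layer.
interface AudioController {
  muteSelf(): ReturnCode;
}

// Optional module layer.
interface WhiteboardModule {
  open(): ReturnCode;
}

// Meeting service facade: the entry point to feature controllers.
interface MeetingFacade {
  audio: AudioController;
  whiteboard?: WhiteboardModule; // May be absent, so callers must check.
}

// Settings layer, kept separate from in-meeting controllers.
interface SettingsService {
  setAutoJoinAudio(enabled: boolean): ReturnCode;
}

// Bootstrap/auth layer: gates access to the other layers.
class SdkBootstrap {
  private authenticated = false;

  authenticate(token: string): boolean {
    this.authenticated = token.length > 0; // Placeholder for real auth.
    return this.authenticated;
  }

  getMeetingService(): MeetingFacade {
    this.requireAuth();
    return { audio: { muteSelf: () => 0 } }; // No whiteboard in this fake.
  }

  getSettingsService(): SettingsService {
    this.requireAuth();
    return { setAutoJoinAudio: () => 0 };
  }

  private requireAuth(): void {
    if (!this.authenticated) {
      throw new Error("Authenticate before requesting services");
    }
  }
}

const bootstrap = new SdkBootstrap();
bootstrap.authenticate("example-token");
const meeting = bootstrap.getMeetingService();
const muteCode = meeting.audio.muteSelf();
const whiteboardCode = meeting.whiteboard?.open();
console.log(muteCode, whiteboardCode); // prints: 0 undefined
```

Typing optional modules as optional properties lets the compiler (with `strictNullChecks` on) flag call sites that skip the availability check.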

## Universal pattern

1. Get the service or controller.
2. Register event callbacks before invoking the action, so no result is missed.
3. Invoke the async action.
4. Handle the result or error code delivered to the callback.
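
A minimal sketch of the four steps against a fake controller. `FakeMeetingController`, `onJoinResult`, `join`, and the numeric codes are hypothetical, not SDK APIs. `deliverPending` stands in for the SDK firing the callback at a later time.

```typescript
// Hypothetical names and codes; not Zoom SDK APIs. Assumption: 0 means success.
type JoinResult = { code: number };

class FakeMeetingController {
  private callback?: (result: JoinResult) => void;
  private pending: JoinResult[] = [];

  onJoinResult(callback: (result: JoinResult) => void): void {
    this.callback = callback;
  }

  // Returns an immediate code; the final outcome arrives via the callback.
  join(meetingId: string): number {
    if (meetingId === "") return 1; // Request rejected, no callback follows.
    this.pending.push({ code: 0 });
    return 0;
  }

  // Simulates deferred delivery; results are dropped if no callback is set.
  deliverPending(): void {
    for (const result of this.pending.splice(0)) {
      this.callback?.(result);
    }
  }
}

const events: string[] = [];

// 1. Get the controller.
const controller = new FakeMeetingController();

// 2. Register the callback before invoking the action.
controller.onJoinResult((result) => {
  // 4. Handle the result or error code.
  events.push(result.code === 0 ? "joined" : `join failed: ${result.code}`);
});

// 3. Invoke the action and check whether the request was accepted.
const requestCode = controller.join("example-meeting-id");
events.push(requestCode === 0 ? "requested" : `rejected: ${requestCode}`);

controller.deliverPending();
console.log(events.join(" -> ")); // prints: requested -> joined
```

In this sketch the immediate return code only says the request was accepted. App state should change when the callback reports the outcome.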

## Implementation guidance

- Centralize callback routing in one internal event bus.
- Use typed wrapper methods per module to reduce invocation mistakes.
- Log SDK return codes consistently for diagnostics.
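
These three guidelines can be combined as in the sketch below. The event names, `NativeAudio`, `AudioWrapper`, `logReturnCode`, and the log format are assumptions made for illustration, and the native object is a fake rather than the real SDK binding.

```typescript
// Hypothetical names throughout; not Zoom SDK APIs. Assumption: 0 means success.
interface BusEvents {
  "audio:status": { userId: number; muted: boolean };
  "meeting:status": { status: string };
}

// One internal bus: event names and payload types are checked at compile time.
class EventBus<E> {
  private handlers = new Map<keyof E, Array<(payload: unknown) => void>>();

  on<K extends keyof E>(event: K, handler: (payload: E[K]) => void): void {
    const list = this.handlers.get(event) ?? [];
    list.push(handler as (payload: unknown) => void);
    this.handlers.set(event, list);
  }

  emit<K extends keyof E>(event: K, payload: E[K]): void {
    (this.handlers.get(event) ?? []).forEach((handler) => handler(payload));
  }
}

// Consistent return-code logging: one format for every module.
const logLines: string[] = [];
function logReturnCode(moduleName: string, method: string, code: number): number {
  logLines.push(`${moduleName}.${method} -> ${code} (${code === 0 ? "ok" : "error"})`);
  return code;
}

// Assumed shape of the underlying binding.
interface NativeAudio {
  setStatusCallback(cb: (userId: number, muted: boolean) => void): void;
  mute(userId: number): number;
}

// Typed per-module wrapper: forwards callbacks to the bus and logs each call.
class AudioWrapper {
  private native: NativeAudio;

  constructor(native: NativeAudio, bus: EventBus<BusEvents>) {
    this.native = native;
    native.setStatusCallback((userId, muted) => bus.emit("audio:status", { userId, muted }));
  }

  mute(userId: number): boolean {
    return logReturnCode("audio", "mute", this.native.mute(userId)) === 0;
  }
}

// Fake binding that fires its callback synchronously to keep the demo short.
let statusCallback: (userId: number, muted: boolean) => void = () => {};
const fakeNative: NativeAudio = {
  setStatusCallback: (cb) => {
    statusCallback = cb;
  },
  mute: (userId) => {
    if (userId < 0) return 2; // Made-up error code.
    statusCallback(userId, true);
    return 0;
  },
};

const bus = new EventBus<BusEvents>();
const mutedUsers: number[] = [];
bus.on("audio:status", ({ userId, muted }) => {
  if (muted) mutedUsers.push(userId);
});

const audio = new AudioWrapper(fakeNative, bus);
audio.mute(7);
audio.mute(-1);
console.log(logLines.join("; ")); // prints: audio.mute -> 0 (ok); audio.mute -> 2 (error)
```

With this layout, UI code subscribes to the bus instead of registering SDK callbacks directly, so each callback is registered in one place.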
