# Authentication Pattern

## Backend

- Accept the meeting context inputs from the client.
- Generate a short-lived Meeting SDK JWT.
- Return the token only to an authenticated Electron client session.
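
The backend steps above can be sketched as a framework-agnostic handler. This is a minimal sketch, using HS256 signing, the claim names `sdkKey`, `mn`, `role`, `iat`, `exp`, and `tokenExp`, role values `0` (participant) and `1` (host), and a 2-hour token lifetime. The function names and the `session` shape are hypothetical.

```javascript
const { createHmac } = require("node:crypto");

// Encode one JWT segment: JSON serialized, then base64url encoded.
const encodeSegment = (value) =>
  Buffer.from(JSON.stringify(value)).toString("base64url");

// Hypothetical helper: builds an HS256 JWT.
function createSdkJwt({ sdkKey, sdkSecret, meetingNumber, role, ttlSeconds = 60 * 60 * 2 }) {
  const iat = Math.floor(Date.now() / 1000) - 30; // backdate 30 s for clock skew
  const exp = iat + ttlSeconds;
  const header = { alg: "HS256", typ: "JWT" };
  const payload = { sdkKey, mn: meetingNumber, role, iat, exp, tokenExp: exp };
  const signingInput = `${encodeSegment(header)}.${encodeSegment(payload)}`;
  const signature = createHmac("sha256", sdkSecret)
    .update(signingInput)
    .digest("base64url");
  return { token: `${signingInput}.${signature}`, exp };
}

// Hypothetical handler: `session` is assumed to come from your own login layer.
function handleTokenRequest(session, body, env = process.env) {
  if (!session || !session.userId) {
    return { status: 401, body: { error: "not authenticated" } };
  }
  const { meetingNumber, role } = body || {};
  if (!/^\d+$/.test(String(meetingNumber)) || (role !== 0 && role !== 1)) {
    return { status: 400, body: { error: "invalid meeting context" } };
  }
  // Do not trust the client's role claim; check it against the session.
  if (role === 1 && !session.canHost) {
    return { status: 403, body: { error: "host role not allowed" } };
  }
  const result = createSdkJwt({
    sdkKey: env.ZOOM_SDK_KEY,
    sdkSecret: env.ZOOM_SDK_SECRET, // backend only
    meetingNumber: String(meetingNumber),
    role,
  });
  return { status: 200, body: result };
}
```

Returning `exp` next to the token lets the client schedule a refresh without decoding the JWT.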

## Electron app

1. Initialize the SDK.
2. Pass the SDK JWT to the auth module.
3. Wait for the auth callback to report success.
4. Join or start the meeting.
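
The ordering above matters because the auth result arrives through a callback. One way to enforce it is to wrap that callback in a promise. In this sketch, `sdk` is a hypothetical adapter you write around the Meeting SDK: its methods (`init`, `onAuthResult`, `authenticate`, `join`) and the `{ ok, code }` result shape are assumptions, not the SDK's API. `fetchSdkJwt` and the 15 s timeout are also illustrative.

```javascript
// Resolve when the (hypothetical) adapter reports auth success; reject on
// an error result or when no callback arrives within `timeoutMs`.
function waitForAuth(sdk, jwt, timeoutMs) {
  return new Promise((resolve, reject) => {
    const timer = setTimeout(
      () => reject(new Error(`SDK auth timed out after ${timeoutMs} ms`)),
      timeoutMs
    );
    // Register the callback before sending the JWT so no result is missed.
    sdk.onAuthResult((result) => {
      clearTimeout(timer);
      if (result.ok) {
        resolve();
      } else {
        // Include the result code, never the token, in the error message.
        reject(new Error(`SDK auth failed with code ${result.code}`));
      }
    });
    sdk.authenticate(jwt);
  });
}

// `fetchSdkJwt` is a hypothetical call to your backend that returns the JWT.
async function authenticateAndJoin(sdk, fetchSdkJwt, meeting, timeoutMs = 15000) {
  await sdk.init(); // step 1
  const jwt = await fetchSdkJwt(meeting);
  await waitForAuth(sdk, jwt, timeoutMs); // steps 2 and 3
  return sdk.join(meeting); // step 4, reached only after auth succeeds
}
```

A rejected auth promise stops the function before `join`, so the caller sees the auth error rather than a later join failure.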

## Guardrails

- Refresh the token shortly before it expires.
- Fail fast on auth callback errors and log enough detail to act on them.
- Do not ship the SDK secret or signing logic in the Electron bundle; keep both on the backend.
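
The refresh guardrail can be sketched as a small in-memory cache that asks the backend for a new token once the current one is close to expiry. This assumes a hypothetical `fetchToken` that resolves to `{ token, exp }`, with `exp` in Unix seconds; the 300 s margin is an illustrative default.

```javascript
// Returns an async getter for one meeting context. The client holds only the
// issued token in memory; it never sees the SDK secret.
function createTokenProvider(fetchToken, { marginSeconds = 300, now = Date.now } = {}) {
  let cached = null; // assumed shape: { token, exp }

  return async function getToken() {
    const nowSeconds = Math.floor(now() / 1000);
    // Fetch on first use, or when the remaining lifetime is within the margin.
    if (cached === null || cached.exp - nowSeconds <= marginSeconds) {
      cached = await fetchToken(); // errors propagate to the caller
    }
    return cached.token;
  };
}
```

Call `getToken()` before each auth attempt. The margin leaves room for clock skew and request latency, and the injectable `now` makes the expiry logic testable.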
