# Join Meeting Pattern

## Flow

1. Collect the meeting number and display name, and choose a passcode/credential strategy.
2. Confirm that SDK authentication has completed.
3. Call the join or start meeting API through the meeting service.
4. Wait for the in-meeting callbacks that confirm the client has entered the meeting.
5. Initialize the controllers the app requires (audio/video/chat/share/participants).
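
A minimal sketch of how these steps could be ordered, shown for the join path. `MeetingAdapter`, its methods, the status strings, and `joinMeeting` are hypothetical names for a thin wrapper around the SDK; they are not the Meeting SDK's actual API.

```typescript
// Hypothetical status values; map the SDK's real callbacks onto these.
type MeetingStatus = "connecting" | "in-meeting" | "failed";
type ControllerName = "audio" | "video" | "chat" | "share" | "participants";

// Step 1: values collected from the user (field names are assumptions).
interface JoinInput {
  meetingNumber: string;
  displayName: string;
  passcode?: string;
}

// Hypothetical wrapper around the SDK's auth state and meeting service.
interface MeetingAdapter {
  isAuthenticated(): boolean;
  // Returns an unsubscribe function. Assumed not to fire during registration.
  onStatus(listener: (status: MeetingStatus) => void): () => void;
  join(input: JoinInput): void;
  initController(name: ControllerName): void;
}

async function joinMeeting(
  sdk: MeetingAdapter,
  input: JoinInput,
  controllers: ControllerName[],
): Promise<void> {
  // Step 2: refuse to continue until SDK auth has completed.
  if (!sdk.isAuthenticated()) {
    throw new Error("SDK auth has not completed");
  }

  await new Promise<void>((resolve, reject) => {
    // Step 4: subscribe before calling join so no status callback is missed.
    const unsubscribe = sdk.onStatus((status) => {
      if (status === "connecting") return; // not a terminal state yet
      unsubscribe();
      if (status === "in-meeting") resolve();
      else reject(new Error("Join failed"));
    });

    // Step 3: issue the join call and clean up if it throws synchronously.
    try {
      sdk.join(input);
    } catch (err) {
      unsubscribe();
      reject(err);
    }
  });

  // Step 5: initialize controllers only after the in-meeting callback.
  for (const name of controllers) {
    sdk.initController(name);
  }
}
```

In this sketch the listener is registered before the join call, and controllers are initialized only once the in-meeting status arrives. A production version would likely add a timeout in case no terminal status is ever reported.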

## Operational checks

- Validate the meeting number format before calling the SDK.
- Normalize role-specific fields, since the attendee join flow and the host start flow take different inputs.
- Apply default settings (audio/video/share) before joining, where the SDK supports it.
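
One way to run these checks in a single step before the SDK call is sketched here. The `hostCredential` field, the default values, and all type and function names are assumptions for illustration; confirm the real format and parameters against the SDK reference.

```typescript
// Hypothetical settings shape; the real SDK options may differ.
interface MediaSettings {
  audioOn: boolean;
  videoOn: boolean;
  shareEnabled: boolean;
}

// Assumed defaults, chosen only for illustration.
const DEFAULT_SETTINGS: MediaSettings = {
  audioOn: true,
  videoOn: false,
  shareEnabled: true,
};

// Hypothetical raw form input from the UI.
interface JoinForm {
  role: "attendee" | "host";
  meetingNumber: string;
  displayName: string;
  passcode?: string;
  hostCredential?: string; // placeholder for whatever the host start flow needs
  settings?: Partial<MediaSettings>;
}

interface RequestBase {
  meetingNumber: string;
  displayName: string;
  settings: MediaSettings;
}

// Each role carries only the fields its flow uses.
type MeetingRequest =
  | (RequestBase & { action: "join"; passcode: string })
  | (RequestBase & { action: "start"; hostCredential: string });

function normalizeMeetingNumber(raw: string): string {
  // Strip the spaces and hyphens users often paste along with the number.
  const digits = raw.replace(/[\s-]/g, "");
  // The meeting number must be digits only.
  if (!/^\d+$/.test(digits)) {
    throw new Error("Invalid meeting number");
  }
  return digits;
}

function buildRequest(form: JoinForm): MeetingRequest {
  const overrides = form.settings ?? {};
  const base: RequestBase = {
    meetingNumber: normalizeMeetingNumber(form.meetingNumber),
    displayName: form.displayName.trim(),
    // Fall back to a default for every setting the user left unset.
    settings: {
      audioOn: overrides.audioOn ?? DEFAULT_SETTINGS.audioOn,
      videoOn: overrides.videoOn ?? DEFAULT_SETTINGS.videoOn,
      shareEnabled: overrides.shareEnabled ?? DEFAULT_SETTINGS.shareEnabled,
    },
  };

  if (form.role === "host") {
    // Assumption: the host start flow cannot proceed without a credential.
    if (!form.hostCredential) {
      throw new Error("Host start requires a credential");
    }
    return { ...base, action: "start", hostCredential: form.hostCredential };
  }
  return { ...base, action: "join", passcode: form.passcode ?? "" };
}
```

The `action` discriminant lets the caller branch between join and start, and it keeps host credentials out of attendee requests.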
