# Raw Data Pattern

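Raw data flows are an advanced integration path and require hardening against performance overhead, sensitive data exposure, and native addon version mismatches.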

## Typical use cases

- Local AI processing.
- Quality monitoring.
- Compliance capture.

## Pattern

1. Enable the raw data module after the meeting join completes.
2. Subscribe to the streams relevant to the use case.
3. Transfer frames/samples through a controlled IPC/data path.
4. Apply backpressure and buffering, and handle shutdown cleanly.
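
The four steps above can be sketched as a small pipeline. This is a minimal sketch, not the SDK's API: `RawFrame`, `RawDataSource`, `FrameChannel`, `RawFramePipeline`, and the two limits are hypothetical names standing in for your own wrappers around the raw data module and the IPC path. It assumes a drop-oldest bounded queue for buffering and consumer acknowledgements for backpressure.

```typescript
// Hypothetical types for illustration; these are not Zoom SDK names.
interface RawFrame {
  streamId: string;
  timestampMs: number;
  data: Uint8Array;
}

interface RawDataSource {
  enable(): void;
  // Assumed to return a function that cancels the subscription.
  subscribe(streamId: string, onFrame: (frame: RawFrame) => void): () => void;
  disable(): void;
}

interface FrameChannel {
  send(frame: RawFrame): void;
}

class RawFramePipeline {
  dropped = 0;
  private readonly source: RawDataSource;
  private readonly channel: FrameChannel;
  private readonly maxQueued: number;
  private readonly maxInFlight: number;
  private queue: RawFrame[] = [];
  private unsubscribers: Array<() => void> = [];
  private inFlight = 0;
  private running = false;

  constructor(
    source: RawDataSource,
    channel: FrameChannel,
    maxQueued: number,
    maxInFlight: number,
  ) {
    this.source = source;
    this.channel = channel;
    this.maxQueued = maxQueued;
    this.maxInFlight = maxInFlight;
  }

  // Steps 1 and 2: call once the meeting join has completed.
  start(streamIds: string[]): void {
    if (this.running) return;
    this.source.enable();
    this.running = true;
    this.unsubscribers = streamIds.map((id) =>
      this.source.subscribe(id, (frame) => this.enqueue(frame)),
    );
  }

  // Step 4 (backpressure): the consumer acknowledges each processed frame.
  ack(): void {
    if (this.inFlight > 0) this.inFlight--;
    this.pump();
  }

  // Step 4 (shutdown): stop intake first, then release buffers and the module.
  stop(): void {
    if (!this.running) return;
    this.running = false;
    this.unsubscribers.forEach((unsubscribe) => unsubscribe());
    this.unsubscribers = [];
    this.queue = [];
    this.inFlight = 0;
    this.source.disable();
  }

  private enqueue(frame: RawFrame): void {
    if (!this.running) return;
    // Step 4 (buffering): evict the oldest frame when the queue is full.
    if (this.queue.length >= this.maxQueued) {
      this.queue.shift();
      this.dropped++;
    }
    // Copy the bytes, assuming the source may reuse its buffer after the callback.
    this.queue.push({ ...frame, data: new Uint8Array(frame.data) });
    this.pump();
  }

  // Step 3: send only while the consumer has spare capacity.
  private pump(): void {
    while (this.running && this.inFlight < this.maxInFlight) {
      const next = this.queue.shift();
      if (next === undefined) return;
      this.inFlight++;
      this.channel.send(next);
    }
  }
}
```

Dropping the oldest frame keeps memory bounded and favors fresh data, which suits local AI processing and quality monitoring. Compliance capture may not tolerate drops, so it likely needs a different overflow policy, such as spooling to protected storage.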

## Risks

- Performance overhead if frame handling is not bounded.
- Sensitive data exposure if raw buffers are not protected.
- Version mismatches if native addon dependencies are not kept aligned.
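
Two small guards can reduce the data exposure and version mismatch risks. This is a sketch under stated assumptions: `withWipedBuffer`, `findAddonMismatches`, `AddonBuildInfo`, and `RuntimeVersions` are hypothetical names, and it assumes your build records which Electron major version and Node module ABI the native addon was built for.

```typescript
// Hypothetical helper: run a synchronous consumer, then zero the buffer.
// The wipe also runs if the consumer throws.
function withWipedBuffer<T>(data: Uint8Array, consume: (data: Uint8Array) => T): T {
  try {
    return consume(data);
  } finally {
    data.fill(0);
  }
}

// Hypothetical metadata, assumed to be recorded when the addon is built.
interface AddonBuildInfo {
  electronMajor: number;
  modulesAbi: string;
}

// The subset of process.versions this check reads.
interface RuntimeVersions {
  electron?: string;
  modules?: string;
}

// Hypothetical helper: returns one message per mismatch, empty when aligned.
function findAddonMismatches(build: AddonBuildInfo, runtime: RuntimeVersions): string[] {
  const problems: string[] = [];
  // parseInt reads the leading major number; a missing version yields NaN.
  const electronMajor = Number.parseInt(runtime.electron ?? "", 10);
  if (electronMajor !== build.electronMajor) {
    problems.push(
      `Electron major: built for ${build.electronMajor}, running ${runtime.electron ?? "unknown"}`,
    );
  }
  if (runtime.modules !== build.modulesAbi) {
    problems.push(
      `Module ABI: built for ${build.modulesAbi}, running ${runtime.modules ?? "unknown"}`,
    );
  }
  return problems;
}
```

Pass `process.versions` as `runtime` before loading the addon and refuse to enable raw data if any mismatch is reported. The check may be stricter than needed for addons built on Node-API, which is ABI-stable across versions. Wiping is best effort: it clears only the buffer it is given, not copies made by IPC serialization or by the consumer.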
