# Setup Guide

This guide covers how to structure the integration; it does not provide one-click install scripts.

## Prerequisites

- Electron and Node.js versions compatible with your chosen SDK package.
- Native build toolchain for compiling the Node addon (for example, the C++ compiler and Python that `node-gyp` requires).
- Backend endpoint that signs SDK JWTs.
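
The signing endpoint might look like the following minimal sketch, which builds an HS256 JWT with Node's built-in `crypto` module. The claim names (`appKey`, `iat`, `exp`, `tokenExp`), the two-hour lifetime, the 30-second backdate, and the `/sdk-jwt` route are assumptions to check against the authentication docs for your SDK version. `signSdkJwt`, `createJwtHandler`, and `isAuthorized` are hypothetical names.

```javascript
const { createHmac } = require("node:crypto");

// Serialize an object as a base64url-encoded JWT segment.
const encodeSegment = (value) =>
  Buffer.from(JSON.stringify(value)).toString("base64url");

// Hypothetical helper: returns a signed HS256 JWT string.
function signSdkJwt({
  sdkKey,
  sdkSecret,
  nowSeconds = Math.floor(Date.now() / 1000),
  ttlSeconds = 2 * 60 * 60, // assumption: two-hour lifetime
}) {
  const iat = nowSeconds - 30; // assumption: backdate to tolerate clock skew
  const exp = iat + ttlSeconds;
  const header = { alg: "HS256", typ: "JWT" };
  // Assumption: claim names; verify them for your SDK version.
  const payload = { appKey: sdkKey, iat, exp, tokenExp: exp };

  const signingInput = `${encodeSegment(header)}.${encodeSegment(payload)}`;
  const signature = createHmac("sha256", sdkSecret)
    .update(signingInput)
    .digest("base64url");
  return `${signingInput}.${signature}`;
}

// Hypothetical helper: builds a (req, res) handler for node:http.
// isAuthorized is your own session or token check (sync or async).
function createJwtHandler({ sdkKey, sdkSecret, isAuthorized }) {
  return async (req, res) => {
    const reply = (status, body) => {
      res.writeHead(status, {
        "Content-Type": "application/json",
        "Cache-Control": "no-store", // tokens must not be cached
      });
      res.end(JSON.stringify(body));
    };

    // Assumption: route and method.
    if (req.method !== "POST" || req.url !== "/sdk-jwt") {
      return reply(404, { error: "not_found" });
    }
    try {
      if (!(await isAuthorized(req))) {
        return reply(401, { error: "unauthorized" });
      }
      // Only the signed token leaves the server, never the secret.
      return reply(200, { token: signSdkJwt({ sdkKey, sdkSecret }) });
    } catch {
      return reply(500, { error: "internal_error" });
    }
  };
}

module.exports = { signSdkJwt, createJwtHandler };
```

The handler can be passed to `http.createServer(...)` behind TLS, with the key and secret loaded from server-side configuration. Requiring `isAuthorized` keeps the endpoint from issuing tokens to anonymous callers.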

## Minimal setup checklist

1. Add the Meeting SDK Electron package and its native artifacts.
2. Wire preload and main process APIs so the renderer can request SDK calls.
3. Implement a secure backend endpoint for JWT generation.
4. Add app-level lifecycle handlers for init, auth, and join.
5. Add structured logging around SDK callbacks and error codes.
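
Steps 4 and 5 can be sketched as a small state machine in the main process that enforces the init, auth, join order and writes one JSON log line per event. The `sdk` object here is a hypothetical adapter that you write around the SDK's callbacks, not the SDK's own API. Its `init`, `auth`, and `join` methods, the convention that code `0` means success, `fetchJwt`, and the state names are all assumptions.

```javascript
// Hypothetical wrapper that enforces the init -> auth -> join order.
class MeetingLifecycle {
  // sdk: hypothetical adapter whose methods resolve to a numeric result code.
  // fetchJwt: hypothetical function that requests a token from your backend.
  // write: sink for log lines.
  constructor({ sdk, fetchJwt, write = console.log }) {
    this.sdk = sdk;
    this.fetchJwt = fetchJwt;
    this.write = write;
    this.state = "idle";
  }

  // Emit one JSON object per line. Tokens and passcodes are never passed in.
  #log(fields) {
    this.write(JSON.stringify({ ts: new Date().toISOString(), ...fields }));
  }

  async #run(step, from, to, call) {
    if (this.state !== from) {
      throw new Error(`cannot ${step} while in state "${this.state}"`);
    }
    // The pending state rejects overlapping calls while this step is running.
    this.state = `${step}:pending`;
    this.#log({ step, event: "start" });
    try {
      const code = await call();
      if (code !== 0) {
        // Assumption: 0 means success; map real SDK codes in the adapter.
        throw Object.assign(new Error(`${step} failed`), { code });
      }
      this.state = to;
      this.#log({ step, event: "ok" });
    } catch (err) {
      this.state = from; // roll back so the step can be retried
      this.#log({ step, event: "error", code: err.code ?? null });
      throw err;
    }
  }

  init() {
    return this.#run("init", "idle", "initialized", () => this.sdk.init());
  }

  auth() {
    return this.#run("auth", "initialized", "authenticated", async () =>
      this.sdk.auth(await this.fetchJwt())
    );
  }

  join(options) {
    return this.#run("join", "authenticated", "inMeeting", () =>
      this.sdk.join(options)
    );
  }
}

module.exports = { MeetingLifecycle };
```

Routing every step through one method keeps ordering checks and log fields consistent, so a failed step shows up in the logs with its name and error code.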

## Security baseline

- Keep the SDK secret off the client; sign JWTs only on the backend.
- Protect any raw data transport with encryption and access controls.
- Validate every IPC message that crosses between the renderer and main processes.
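
One way to apply the IPC rule is to check both the sender and the payload in the main process before any SDK call runs. This is a minimal sketch: the `meeting:join` channel, the field names and limits, `trustedUrl`, and `joinMeeting` are hypothetical, and Electron's `ipcMain` is passed in as an argument so the checks can run outside Electron.

```javascript
// Hypothetical validator: returns a fresh object with only known fields.
function parseJoinRequest(input) {
  if (typeof input !== "object" || input === null) {
    throw new TypeError("payload must be an object");
  }
  const { meetingNumber, displayName, passcode = "" } = input;

  // Assumption: meeting numbers are 9 to 11 digits.
  if (typeof meetingNumber !== "string" || !/^\d{9,11}$/.test(meetingNumber)) {
    throw new TypeError("invalid meetingNumber");
  }
  // Assumption: length limits chosen for illustration.
  if (
    typeof displayName !== "string" ||
    displayName.trim() === "" ||
    displayName.length > 64
  ) {
    throw new TypeError("invalid displayName");
  }
  if (typeof passcode !== "string" || passcode.length > 32) {
    throw new TypeError("invalid passcode");
  }
  return { meetingNumber, displayName: displayName.trim(), passcode };
}

// Accept only frames showing the app's own page, ignoring query and hash.
function isTrustedSender(event, trustedUrl) {
  const frame = event.senderFrame; // may be null if the frame is gone
  return Boolean(frame) && frame.url.split(/[?#]/)[0] === trustedUrl;
}

// Hypothetical wiring: joinMeeting is your own function that calls the SDK.
function registerMeetingIpc({ ipcMain, trustedUrl, joinMeeting }) {
  ipcMain.handle("meeting:join", async (event, payload) => {
    if (!isTrustedSender(event, trustedUrl)) {
      throw new Error("untrusted sender");
    }
    return joinMeeting(parseJoinRequest(payload));
  });
}

module.exports = { parseJoinRequest, registerMeetingIpc };
```

On the preload side, expose one narrow method per action rather than `ipcRenderer` itself, for example `contextBridge.exposeInMainWorld("meeting", { join: (args) => ipcRenderer.invoke("meeting:join", args) })`, where `meeting` is a hypothetical name.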
