# Electron API Reference

Primary crawled references:

- `raw-docs/developers.zoom.us/docs/meeting-sdk/electron.md`
- `raw-docs/developers.zoom.us/docs/meeting-sdk/electron/download-and-install.md`
- `raw-docs/marketplacefront.zoom.us/sdk/meeting-sdk/electron/index.md`

The reference set includes the generated JS wrapper documentation, plus module docs for:

- auth and SDK bootstrap
- meeting service and feature controllers
- settings controllers
- raw data and advanced modules

Use the [Module Map](module-map.md) to navigate quickly by feature area.
