# Common Issues

## SDK initializes but join fails

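- Verify that the auth callback reported success before calling join; successful initialization alone does not confirm authentication.
- Validate the format of the meeting number and passcode.
- For the start flow, confirm the role and any host-specific fields.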
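These checks can run as a preflight step so the failure is reported before the SDK call. A minimal sketch: `MeetingRequest`, `preflight`, and `hostToken` are hypothetical names rather than SDK identifiers.

```typescript
// Hypothetical request shape; map these fields to your SDK version's parameters.
interface MeetingRequest {
  mode: "join" | "start";
  meetingNumber: string;
  passcode?: string;
  hostToken?: string; // hypothetical stand-in for a host-specific field
}

// Returns a list of problems; an empty list means all checks passed.
function preflight(authSucceeded: boolean, req: MeetingRequest): string[] {
  const problems: string[] = [];

  // Should be true only after the auth callback has reported success.
  if (!authSucceeded) problems.push("auth-not-confirmed");

  // Digits only once spaces and hyphens are removed.
  const digits = req.meetingNumber.replace(/[\s-]/g, "");
  if (!/^\d+$/.test(digits)) problems.push("bad-meeting-number");

  // Flags leading or trailing whitespace, e.g. from a pasted passcode.
  if (req.passcode !== undefined && req.passcode !== req.passcode.trim()) {
    problems.push("passcode-whitespace");
  }

  // The start flow needs host data that the join flow does not.
  if (req.mode === "start" && !req.hostToken) problems.push("missing-host-field");

  return problems;
}
```

Returning every problem at once, rather than stopping at the first, gives a single log line that shows which checks failed.
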

## Native addon load failures

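- Check that the addon's ABI matches the one your Electron runtime expects; Electron's ABI can differ from that of the system Node.js used at build time.
- Rebuild native modules against your Electron version.
- Confirm that binaries for the target platform are present in both the packaged app and the paths loaded at runtime.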
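The load error usually indicates which of these checks applies. A minimal sketch, assuming Node's `MODULE_NOT_FOUND` error code for an unresolvable path and the `NODE_MODULE_VERSION` text in its ABI mismatch message; `diagnoseAddonLoad` and the result labels are hypothetical.

```typescript
// Hypothetical labels for the outcomes this helper distinguishes.
type LoadDiagnosis = "ok" | "missing-binary" | "abi-mismatch" | "other";

// Hypothetical helper: runs the supplied loader and classifies any error it throws.
function diagnoseAddonLoad(load: () => unknown): LoadDiagnosis {
  try {
    load();
    return "ok";
  } catch (err) {
    const { code, message } = (err ?? {}) as { code?: string; message?: string };

    // The path could not be resolved: check packaged and runtime paths.
    if (code === "MODULE_NOT_FOUND") return "missing-binary";

    // Assumption: ABI mismatch messages mention NODE_MODULE_VERSION.
    if ((message ?? "").includes("NODE_MODULE_VERSION")) return "abi-mismatch";

    // Anything else, e.g. a wrong architecture or a missing dependent library.
    return "other";
  }
}
```

In a CommonJS main process this could be called as `diagnoseAddonLoad(() => require(addonPath))`, where `addonPath` is your own path to the addon. Logging `process.versions.electron`, `process.versions.modules`, `process.platform`, and `process.arch` next to the result shows which runtime a rebuild has to target.
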

## Callback silence or partial feature behavior

- Register controller callbacks before invoking actions; events fired before registration can be missed.
- Initialize singletons in one process only, not once per process.
- Confirm that the feature is available for the account type and meeting type.
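The ordering and single-owner rules can be enforced in code so that violations fail loudly instead of silently. A minimal sketch: `CallbackGuard`, `getGuard`, and any event names are hypothetical, and it assumes the Electron main process (where `process.type` is `"browser"`) owns the SDK.

```typescript
// Hypothetical guard; it wraps your SDK calls and is not part of the SDK.
class CallbackGuard {
  private readonly registered = new Set<string>();

  // `attach` performs the real callback registration; the name is recorded afterwards.
  register(event: string, attach: () => void): void {
    attach();
    this.registered.add(event);
  }

  // Runs `action` only if every required callback has been registered.
  invoke<T>(required: string[], action: () => T): T {
    const missing = required.filter((event) => !this.registered.has(event));
    if (missing.length > 0) {
      throw new Error(`Callbacks not registered: ${missing.join(", ")}`);
    }
    return action();
  }
}

let shared: CallbackGuard | undefined;

// Pass Electron's `process.type`. Assumption: only the main process owns the SDK.
function getGuard(processType: string): CallbackGuard {
  if (processType !== "browser") {
    throw new Error(`SDK access from "${processType}" process is not allowed`);
  }
  if (shared === undefined) shared = new CallbackGuard();
  return shared;
}
```

A module-level variable is a singleton only within one process, which is why the process check is needed. Renderers can reach the owning process over IPC, for example with `ipcRenderer.invoke` and `ipcMain.handle`.
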

## Raw data instability

- Buffer frames in bounded queues and move processing to a separate worker.
- Reduce the frame sampling rate if the renderer or main process saturates.
- Unsubscribe from raw data cleanly when leaving the meeting and during cleanup.
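
One way to combine bounding, sampling, and cleanup is a small buffer between the raw data callback and the consumer. A minimal sketch: `FrameBuffer` and its parameters are hypothetical, and the drop-oldest policy is an assumed choice rather than an SDK requirement.

```typescript
// Hypothetical buffer placed between the raw data callback and a worker.
class FrameBuffer<T> {
  dropped = 0; // frames evicted because the queue was full
  private frames: T[] = [];
  private seen = 0;
  private closed = false;
  private readonly capacity: number;
  private readonly sampleEvery: number;
  private readonly unsubscribe: () => void;

  // Assumes `capacity` and `sampleEvery` are positive integers.
  // `unsubscribe` is a stand-in for your SDK's unsubscribe call.
  constructor(capacity: number, sampleEvery: number, unsubscribe: () => void) {
    this.capacity = capacity;
    this.sampleEvery = sampleEvery;
    this.unsubscribe = unsubscribe;
  }

  // Called from the raw data callback; does no heavy work.
  push(frame: T): void {
    if (this.closed) return; // ignore late frames after cleanup
    if (this.seen++ % this.sampleEvery !== 0) return; // keep 1 of every N frames
    if (this.frames.length >= this.capacity) {
      this.frames.shift(); // assumed policy: evict the oldest frame
      this.dropped += 1;
    }
    this.frames.push(frame);
  }

  // Returns the oldest queued frame, or undefined when the queue is empty.
  take(): T | undefined {
    return this.frames.shift();
  }

  // Safe to call from both the leave and cleanup paths; unsubscribes once.
  close(): void {
    if (this.closed) return;
    this.closed = true;
    this.frames = [];
    this.unsubscribe();
  }
}
```

Dropping the oldest frame favors freshness over completeness, which tends to suit live video better than recording. A steadily rising `dropped` count suggests the consumer cannot keep up and `sampleEvery` should be raised.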
