# Deprecations and Contradictions

The following issues were observed in the crawled docs and the provided SDK package:

## 1. Electron version guidance contradiction

- The package README says to install Electron `33.0.0`.
- The same README says the sample app does not currently support Electron 10 or above, which would rule out `33.0.0`.

Action: treat the README's version text as unreliable, and confirm the supported Electron version against the current official compatibility guidance before rollout.
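
One way to enforce the result of that check is to fail fast on any Electron major version you have not validated. This is a minimal sketch: `assertValidatedElectron` is a hypothetical helper, not an SDK API, and the list of validated majors must come from your own verification rather than from the README.

```typescript
// Hypothetical helper (not part of the Zoom SDK).
// Returns the Electron major version, or throws if it was never validated.
function assertValidatedElectron(
  version: string,
  validatedMajors: readonly number[], // assumption: filled in from your own testing
): number {
  // Accept "33.0.0" or "v33.0.0"; any suffix after the patch number is ignored.
  const match = /^v?(\d+)\.\d+\.\d+/.exec(version);
  if (!match) {
    throw new Error(`Unparseable Electron version: ${version}`);
  }
  const major = Number(match[1]);
  if (validatedMajors.indexOf(major) === -1) {
    throw new Error(
      `Electron ${version} is not validated (allowed majors: ${validatedMajors.join(", ")})`,
    );
  }
  return major;
}
```

In the main process, pass `process.versions.electron` before initializing the SDK. An explicit allow-list avoids encoding either of the README's conflicting statements as a version range.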

## 2. Deprecated module flags in API reference

The crawled API reference flags several areas as deprecated, including the webinar module and some settings-related modules.

Action: avoid new dependencies on deprecated modules; if legacy support is required, isolate them behind adapter interfaces so that a later replacement touches only the adapter.
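
A minimal sketch of that isolation, assuming a deprecated module that reports results as numeric status codes with `0` meaning success. `WebinarPort`, `LegacyWebinarModule`, `promote`, and `LegacyWebinarAdapter` are hypothetical names, not SDK identifiers.

```typescript
// App-owned interface (hypothetical): the only type that app code imports.
interface WebinarPort {
  promoteToPanelist(userId: number): boolean;
}

// Hypothetical stand-in for a deprecated SDK module.
// Assumption: it returns a numeric status code where 0 means success.
interface LegacyWebinarModule {
  promote(userId: number): number;
}

// The only class allowed to call the deprecated module.
class LegacyWebinarAdapter implements WebinarPort {
  private readonly legacy: LegacyWebinarModule;

  constructor(legacy: LegacyWebinarModule) {
    this.legacy = legacy;
  }

  promoteToPanelist(userId: number): boolean {
    // Translate the legacy status code so it does not leak into app code.
    return this.legacy.promote(userId) === 0;
  }
}
```

When the deprecated module is removed, write a second `WebinarPort` implementation; callers stay unchanged.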

## 3. Feature availability caveats

Several module docs include "not supported" notes that depend on the platform, account, or meeting context.

Action: gate each feature behind a runtime capability check and fail gracefully (for example, disable the control instead of throwing).
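
A minimal sketch of such a gate, assuming synchronous calls. `runIfSupported` and `FeatureResult` are hypothetical, and the `isSupported` callback stands in for whatever platform, account, or meeting check applies to the feature.

```typescript
// Hypothetical result type: callers must handle the "unavailable" case.
type FeatureResult<T> =
  | { ok: true; value: T }
  | { ok: false; reason: string };

// Hypothetical helper (not part of the Zoom SDK); assumes synchronous calls.
function runIfSupported<T>(
  feature: string,
  isSupported: () => boolean,
  action: () => T,
): FeatureResult<T> {
  try {
    // Check on every call, because the meeting context can change at runtime.
    if (!isSupported()) {
      return { ok: false, reason: `${feature} is not supported here` };
    }
    return { ok: true, value: action() };
  } catch (err) {
    // Convert a failure in either callback into a result instead of a crash.
    const message = err instanceof Error ? err.message : String(err);
    return { ok: false, reason: `${feature} failed: ${message}` };
  }
}
```

The UI can show `reason` or hide the control when `ok` is `false`. The `catch` branch covers cases where the capability check passes but the call still fails.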

## 4. Python/build toolchain caveat in sample notes

The sample package notes mention `distutils`-related build failures on newer Python versions and suggest using an older Python. (`distutils` was removed from the standard library in Python 3.12.)

Action: pin build tool versions in CI and document the exact toolchain used for your release branch.
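
A minimal sketch of a CI pre-build check, assuming you keep the pinned versions in a tool-to-version map. `findToolchainDrift` and `shipsDistutils` are hypothetical helpers; the 3.12 cutoff is the Python release that removed `distutils` from the standard library.

```typescript
// Hypothetical helper: lists every pinned tool whose detected version differs.
function findToolchainDrift(
  pinned: Record<string, string>, // assumption: your own documented pins
  detected: Record<string, string | undefined>,
): string[] {
  return Object.keys(pinned)
    .filter((tool) => detected[tool] !== pinned[tool])
    .map((tool) => `${tool}: expected ${pinned[tool]}, found ${detected[tool] || "nothing"}`);
}

// Hypothetical helper: true if this Python still bundles distutils (before 3.12).
// Accepts "3.11.9" or "Python 3.11.9".
function shipsDistutils(pythonVersion: string): boolean {
  const match = /(\d+)\.(\d+)/.exec(pythonVersion);
  if (!match) {
    throw new Error(`Unparseable Python version: ${pythonVersion}`);
  }
  const major = Number(match[1]);
  const minor = Number(match[2]);
  return major < 3 || (major === 3 && minor < 12);
}
```

Populate `detected` from sources such as `process.versions.node` and the version number printed by `python3 --version`, then fail the job if the drift list is non-empty. Matching is exact, so a CI image update that bumps only a patch version is also reported.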
