# Version Drift

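Meeting SDK integrations on Electron are sensitive to dependency drift: because they depend on a native addon, a change in the runtime, toolchain, or wrapper package can break a build that previously worked.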

## Drift vectors

- Electron runtime upgrades
- Node ABI changes (reported by `process.versions.modules`)
- Native addon compiler toolchain changes
- Meeting SDK wrapper package updates
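
One way to make these vectors visible is to record a fingerprint of the last tested environment and compare the current one against it. The following is a minimal sketch: `Fingerprint`, `Drift`, `detectDrift`, and all sample values are hypothetical and are not part of the Meeting SDK or Electron.

```typescript
// Hypothetical shape: one field per drift vector.
interface Fingerprint {
  electron: string; // Electron runtime version
  nodeAbi: string; // Node ABI number
  toolchain: string; // label for the compiler that built the native addon
  sdkWrapper: string; // Meeting SDK wrapper version
}

interface Drift {
  field: keyof Fingerprint;
  tested: string;
  current: string;
}

const FIELDS: (keyof Fingerprint)[] = ["electron", "nodeAbi", "toolchain", "sdkWrapper"];

// Hypothetical helper: returns every field whose value differs from the tested baseline.
function detectDrift(tested: Fingerprint, current: Fingerprint): Drift[] {
  return FIELDS.filter((field) => tested[field] !== current[field]).map((field) => ({
    field,
    tested: tested[field],
    current: current[field],
  }));
}

// Placeholder values for illustration only, not real or supported versions.
const baseline: Fingerprint = {
  electron: "1.0.0",
  nodeAbi: "100",
  toolchain: "toolchain-a",
  sdkWrapper: "2.0.0",
};
const afterUpgrade: Fingerprint = { ...baseline, electron: "1.1.0", nodeAbi: "101" };

console.log(detectDrift(baseline, afterUpgrade).map((d) => d.field).join(", "));
// prints "electron, nodeAbi"
```

Inside a running Electron process, `process.versions.electron` and `process.versions.modules` can supply the first two fields. The toolchain and wrapper values would have to be recorded by your own build.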

## Control strategy

1. Pin the exact Electron and Meeting SDK versions you tested.
2. Keep a compatibility matrix in your project docs.
3. Rebuild the native addon and run a smoke test after every runtime change.
4. Run callback and error-code regression tests for the join, start, audio, video, and share flows.
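
Steps 1, 2, and 4 can be sketched as a pre-release check that rejects version ranges, looks the version pair up in the compatibility matrix, and lists any flow without a recorded regression pass. This assumes the matrix is also kept in machine-readable form; `MatrixRow`, `isExactPin`, `checkRelease`, and the sample versions are hypothetical.

```typescript
type Flow = "join" | "start" | "audio" | "video" | "share";

const REQUIRED_FLOWS: Flow[] = ["join", "start", "audio", "video", "share"];

// Hypothetical matrix row: one tested version pair and the flows that passed on it.
interface MatrixRow {
  electron: string;
  sdk: string;
  passedFlows: Flow[];
}

// Accepts three or more numeric parts plus an optional suffix such as "-beta.1".
// Ranges and tags like "^1.0.0", "~1.0.0", "1.x", or "latest" do not match.
function isExactPin(version: string): boolean {
  return /^\d+(\.\d+){2,}(-[0-9A-Za-z.-]+)?$/.test(version);
}

// Hypothetical helper: returns a list of problems; an empty list means the check passed.
function checkRelease(electron: string, sdk: string, matrix: MatrixRow[]): string[] {
  const problems: string[] = [];
  if (!isExactPin(electron)) problems.push(`Electron not pinned: ${electron}`);
  if (!isExactPin(sdk)) problems.push(`SDK not pinned: ${sdk}`);

  const row = matrix.find((r) => r.electron === electron && r.sdk === sdk);
  if (!row) {
    problems.push(`Pair not in matrix: ${electron} + ${sdk}`);
    return problems;
  }

  for (const flow of REQUIRED_FLOWS) {
    if (!row.passedFlows.includes(flow)) problems.push(`Missing regression pass: ${flow}`);
  }
  return problems;
}

// Placeholder versions for illustration only, not real or supported releases.
const compatMatrix: MatrixRow[] = [
  { electron: "1.0.0", sdk: "2.0.0", passedFlows: ["join", "start", "audio", "video"] },
];

console.log(checkRelease("1.0.0", "2.0.0", compatMatrix).join("; "));
// prints "Missing regression pass: share"
```

Returning all problems instead of throwing on the first one lets a CI job report everything in a single run. The rebuild and smoke test in step 3 still need their own job.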
