# Meeting SDK iOS 5-Minute Preflight Runbook

Run these checks before starting deep debugging.

## Skill Doc Standard Note

- The skill entrypoint is `SKILL.md`.
- This runbook is a recommended operational convention, not a required skill file.
- SDK/API names can change between versions; validate current names against the official docs and `raw-docs/` before release.

## 1) Confirm Integration Surface

- Confirm the iOS app embeds the Meeting SDK rather than only opening a REST `join_url`.
- Start with the default (full) UI; move to custom UI only after join/start is stable.
- Wrapper platforms (Web/React Native/Electron) need extra runtime and bridge checks beyond this runbook.

## 2) Confirm Required Credentials

- Meeting SDK app credentials (Client ID and Client Secret); keep the secret on the backend.
- Meeting SDK signature/JWT, generated on the backend.
- Meeting identifiers (`meetingNumber`, password), plus a ZAK (Zoom Access Key) token when the flow starts a meeting as host.
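
A minimal backend sketch of the signature step, assuming an HS256-signed JWT. The claim names (`appKey`, `iat`, `exp`, `tokenExp`), the two-hour lifetime, and the 30-second backdate are assumptions to validate against the current docs; `make_sdk_jwt` and `b64url` are hypothetical helpers.

```python
import base64
import hashlib
import hmac
import json
import time


def b64url(data: bytes) -> str:
    """Hypothetical helper: base64url without padding, as JWT segments require."""
    return base64.urlsafe_b64encode(data).rstrip(b"=").decode("ascii")


def make_sdk_jwt(client_id, client_secret, now=None, ttl_seconds=7200):
    """Hypothetical helper: build an HS256 JWT on the backend."""
    # Assumption: backdating iat by 30 s absorbs small clock differences.
    iat = int(time.time() if now is None else now) - 30
    exp = iat + ttl_seconds  # Assumption: a two-hour lifetime is accepted.
    header = {"alg": "HS256", "typ": "JWT"}
    # Assumption: claim names; confirm them for your SDK version.
    payload = {"appKey": client_id, "iat": iat, "exp": exp, "tokenExp": exp}
    signing_input = ".".join(
        b64url(json.dumps(part, separators=(",", ":")).encode("utf-8"))
        for part in (header, payload)
    )
    # The Client Secret is only used here and is never sent to the device.
    signature = hmac.new(
        client_secret.encode("utf-8"), signing_input.encode("ascii"), hashlib.sha256
    ).digest()
    return f"{signing_input}.{b64url(signature)}"
```

The iOS app should receive only the finished token from the backend.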

## 3) Confirm Lifecycle Order

1. Initialize the SDK and register event handlers.
2. Authenticate the SDK with the backend-generated signature/JWT and wait for success.
3. Join or start the meeting/webinar with role-appropriate credentials.
4. Handle in-meeting events and network/media state updates.
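
The ordering above can be enforced with a small guard that fails loudly on skipped or repeated steps. This is an SDK-agnostic sketch: `Stage` and `Lifecycle` are hypothetical names, not Meeting SDK types, and the same shape ports to the iOS app code.

```python
from enum import IntEnum


class Stage(IntEnum):
    """Hypothetical stages mirroring the lifecycle steps."""
    NEW = 0
    INITIALIZED = 1    # SDK initialized, handlers registered
    AUTHENTICATED = 2  # auth reported success
    IN_MEETING = 3     # join/start completed


class Lifecycle:
    """Hypothetical guard that only allows moving to the next stage."""

    def __init__(self):
        self.stage = Stage.NEW

    def advance(self, target: Stage) -> None:
        # Reject both skips (join before auth) and repeats (auth twice).
        if target != self.stage + 1:
            raise RuntimeError(f"cannot enter {target.name} from {self.stage.name}")
        self.stage = target
```

Call `advance` when a step reports success, not when the request is sent; otherwise a join can race ahead of a pending auth result.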

## 4) Confirm Event/State Handling

- Correlate meeting/session state changes with participant identity and role.
- Handle reconnect and waiting-room transitions as explicit states.
- Keep callback/promise/event handlers idempotent so a repeated event does not trigger a duplicate action.
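
A minimal sketch of an idempotent state handler that tags each action with participant identity and role. `MeetingStateTracker`, the state strings, and the action names are all hypothetical; map them to the states your SDK version actually reports.

```python
class MeetingStateTracker:
    """Hypothetical tracker; state and action names are not SDK identifiers."""

    def __init__(self, participant_id, role):
        self.participant_id = participant_id
        self.role = role
        self.state = "idle"
        self.joined_once = False
        self.actions = []  # (participant_id, role, action) tuples

    def _record(self, action):
        self.actions.append((self.participant_id, self.role, action))

    def on_state(self, new_state):
        # Idempotency: a repeat of the current state is ignored.
        if new_state == self.state:
            return
        self.state = new_state
        if new_state == "waiting_room":
            self._record("show_waiting_room")
        elif new_state == "reconnecting":
            self._record("show_reconnecting")
        elif new_state == "in_meeting":
            # One-time setup runs on the first entry only; re-entry restores media.
            self._record("restore_media" if self.joined_once else "first_join_setup")
            self.joined_once = True
```

The `joined_once` flag keeps a reconnect from re-running first-join setup, which a check on the current state alone would not catch.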

## 5) Confirm Cleanup + Upgrade Posture

- Leave the meeting before releasing SDK resources.
- Remove listeners/subscriptions during component/app teardown.
- Re-check Zoom's quarterly minimum-version enforcement windows before shipping an update.
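
One way to sketch these checks is to register each cleanup step as its resource is acquired, then unwind in reverse order. `EventBus`, `MeetingSession`, and `meets_minimum` are hypothetical, log entries stand in for real SDK calls, and versions are assumed to be dotted integers with the same number of parts.

```python
from contextlib import ExitStack


class EventBus:
    """Hypothetical stand-in for SDK listener registration."""

    def __init__(self):
        self.listeners = []


class MeetingSession:
    """Hypothetical session; log entries replace real SDK calls."""

    def __init__(self, bus, log):
        self._cleanup = ExitStack()
        # Callbacks run last-in, first-out: leave, remove listener, release.
        self._cleanup.callback(log.append, "release_sdk")
        bus.listeners.append(self.on_event)
        self._cleanup.callback(bus.listeners.remove, self.on_event)
        self._cleanup.callback(log.append, "leave_meeting")

    def on_event(self, event):
        pass  # Event handling is out of scope for this sketch.

    def teardown(self):
        # close() drains the stack, so a second call does nothing.
        self._cleanup.close()


def meets_minimum(current, minimum):
    """Hypothetical check; assumes dotted integers of equal length."""
    def parse(version):
        return tuple(int(part) for part in version.split("."))
    # Numeric comparison avoids the string result "1.10.0" < "1.9.0".
    return parse(current) >= parse(minimum)
```

If leaving completes asynchronously, wait for its confirmation before removing listeners so the final state change is not missed.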

## 6) Quick Probes

- Init/auth succeeds before join/start attempt.
- Join/start flow completes once on target platform without stale state.
- Core media controls (audio/video/share) respond to expected events.
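
These probes can be checked against an ordered event log from a test run. A minimal sketch, assuming the app logs the hypothetical event names below (`init_ok`, `auth_ok`, `join_attempt`, `join_ok`, `audio_event`, and so on); `run_probes` is also hypothetical and does not detect stale state.

```python
def run_probes(events, media=("audio", "video", "share")):
    """Hypothetical probe runner; returns failure messages (empty means pass)."""
    def first(name):
        return events.index(name) if name in events else None

    failures = []
    # Event names are assumptions about the app's own logging.
    init, auth, attempt = first("init_ok"), first("auth_ok"), first("join_attempt")
    if None in (init, auth, attempt) or not init < auth < attempt:
        failures.append("init/auth must succeed before join/start")
    # Zero means the flow never finished; more than one suggests duplicate handlers.
    if events.count("join_ok") != 1:
        failures.append("join/start must complete exactly once")
    for kind in media:
        if f"{kind}_event" not in events:
            failures.append(f"no {kind} event observed")
    return failures
```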

## 7) Fast Decision Tree

- 401/signature errors -> check backend signature claims, clock skew, and mismatched app credentials.
- UI loads but cannot join -> check the role, ZAK, and password fields, then the meeting data itself.
- Duplicate or missing events -> check for listeners attached multiple times or detached too early.
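
For the 401/signature branch, decoding the token payload often narrows the cause quickly. A minimal sketch, assuming the claim names `appKey`, `iat`, `exp`, and `tokenExp` and a 60-second skew tolerance; `diagnose_jwt` is a hypothetical debugging helper.

```python
import base64
import json

# Assumption: claim names; confirm them for your SDK version.
REQUIRED_CLAIMS = ("appKey", "iat", "exp", "tokenExp")


def diagnose_jwt(token, expected_client_id, now, max_skew=60):
    """Hypothetical helper: inspect claims only; the signature is NOT verified."""
    segment = token.split(".")[1]
    # Restore the base64 padding that JWT segments omit.
    claims = json.loads(base64.urlsafe_b64decode(segment + "=" * (-len(segment) % 4)))
    problems = [f"missing claim: {name}" for name in REQUIRED_CLAIMS if name not in claims]
    if "appKey" in claims and claims["appKey"] != expected_client_id:
        problems.append("Client ID mismatch")
    # Assumption: max_skew is a local tolerance, not a documented Zoom limit.
    if "iat" in claims and claims["iat"] > now + max_skew:
        problems.append("iat is in the future (clock skew)")
    if "exp" in claims and claims["exp"] <= now:
        problems.append("token expired")
    return problems
```

If the list comes back empty and auth still fails, a wrong Client Secret is a likely remaining cause, since it affects only the signature.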

## 8) Source Checkpoints

### Official docs

- https://developers.zoom.us/docs/meeting-sdk/ios/
- https://marketplacefront.zoom.us/sdk/meeting/ios/annotated.html

### Raw docs in repo

- `raw-docs/developers.zoom.us/docs/meeting-sdk/ios/`
- `raw-docs/marketplacefront.zoom.us/sdk/meeting-sdk/ios/`
