---
name: zoom-meeting-sdk-ios
description: |
  Zoom Meeting SDK for native iOS apps. Use when embedding Zoom meetings in an iOS app with
  default or custom UI, PKCE + SDK auth, host start with ZAK, and mobile lifecycle handling.
user-invocable: false
triggers:
  - "meeting sdk ios"
  - "zoom ios sdk"
  - "mobilertc ios"
  - "ios default ui"
  - "ios custom ui"
  - "join meeting ios"
  - "start meeting ios"
---

# Zoom Meeting SDK (iOS)

Use this skill when building a native iOS app that joins or starts Zoom meetings in-app, with either the default or a custom meeting UI.
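
The PKCE part of the auth flow can be sketched independently of the SDK. The example below is a minimal sketch of generic RFC 7636 verifier and challenge generation, assuming the `S256` challenge method is used. It is written in Python only so the logic is easy to check. The helper names (`base64url`, `make_code_verifier`, `make_code_challenge`) are hypothetical and are not part of the Zoom Meeting SDK.

```python
import base64
import hashlib
import secrets


def base64url(data: bytes) -> str:
    """Hypothetical helper: URL-safe Base64 without '=' padding."""
    return base64.urlsafe_b64encode(data).rstrip(b"=").decode("ascii")


def make_code_verifier() -> str:
    """Hypothetical helper: 32 random bytes encode to a 43-character verifier."""
    return base64url(secrets.token_bytes(32))


def make_code_challenge(verifier: str) -> str:
    """Hypothetical helper. Assumption: the S256 method is used,
    so challenge = BASE64URL(SHA256(ASCII(verifier)))."""
    digest = hashlib.sha256(verifier.encode("ascii")).digest()
    return base64url(digest)


# Generate a fresh pair for each authorization attempt.
verifier = make_code_verifier()
challenge = make_code_challenge(verifier)
```

The challenge goes in the authorization request, and the verifier is held back until the token exchange. In the iOS app, the same steps would typically be written in Swift, for example with `SecRandomCopyBytes` for the random bytes and CryptoKit's `SHA256` for the digest.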

## Start Here

1. [ios.md](ios.md)
2. [concepts/lifecycle-workflow.md](concepts/lifecycle-workflow.md)
3. [concepts/architecture.md](concepts/architecture.md)
4. [examples/join-start-pattern.md](examples/join-start-pattern.md)
5. [scenarios/high-level-scenarios.md](scenarios/high-level-scenarios.md)
6. [references/ios-reference-map.md](references/ios-reference-map.md)
7. [references/environment-variables.md](references/environment-variables.md)
8. [references/versioning-and-compatibility.md](references/versioning-and-compatibility.md)
9. [troubleshooting/common-issues.md](troubleshooting/common-issues.md)

## Key Sources

- Docs: https://developers.zoom.us/docs/meeting-sdk/ios/
- API reference: https://marketplacefront.zoom.us/sdk/meeting/ios/annotated.html
- Broader guide: [../SKILL.md](../SKILL.md)

## Operations

- [RUNBOOK.md](RUNBOOK.md) - 5-minute preflight and debugging checklist.
