# iOS Architecture

## Layer Model

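- App layer (UIKit/SwiftUI): renders meeting state and emits user intents.
- Meeting orchestration layer: owns the meeting state machine and fans delegate events out to observers.
- SDK adapter layer: wraps the MobileRTC services.
- Backend signature/token service: signs SDK credentials and applies role/token policy.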
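
The orchestration layer's two jobs (state machine and delegate fan-out) can be modeled in a few lines. This is a minimal, platform-neutral sketch in Python; an iOS app would express the same shape in Swift. The state names, the transition table, and `MeetingOrchestrator` are hypothetical and are not MobileRTC types.

```python
from enum import Enum
from typing import Callable


class MeetingState(Enum):
    # Hypothetical app-level states, not SDK enum values.
    IDLE = "idle"
    JOINING = "joining"
    IN_MEETING = "in_meeting"
    ENDED = "ended"


# Assumed transition table: each state maps to the states it may move to.
ALLOWED = {
    MeetingState.IDLE: {MeetingState.JOINING},
    MeetingState.JOINING: {MeetingState.IN_MEETING, MeetingState.ENDED},
    MeetingState.IN_MEETING: {MeetingState.ENDED},
    MeetingState.ENDED: {MeetingState.IDLE},
}


class MeetingOrchestrator:
    """Hypothetical owner of meeting state that notifies many observers."""

    def __init__(self) -> None:
        self.state = MeetingState.IDLE
        self._observers = []

    def subscribe(self, observer: Callable[[MeetingState], None]) -> None:
        self._observers.append(observer)

    def transition(self, new_state: MeetingState) -> bool:
        # Reject duplicate or out-of-order events instead of forwarding them.
        if new_state not in ALLOWED[self.state]:
            return False
        self.state = new_state
        # Fan out in subscription order; iterate over a copy so an observer
        # can subscribe another one during the callback.
        for observer in list(self._observers):
            observer(new_state)
        return True
```

Because every event passes through `transition`, observers only ever see sequences that the table permits.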

## Reference Flow

```text
iOS UI -> Meeting Coordinator -> Backend Sign Service -> Meeting SDK
   ^            |                        |                  |
   |            v                        v                  v
User intents  Local state store     Role/token policy   SDK delegates/events
```
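
One way to read this flow is a single join intent traveling end to end, assuming the coordinator fetches a token from the sign service and hands it to the SDK adapter. The sketch below is platform-neutral Python and synchronous for brevity. `SignService`, `SdkAdapter`, `MeetingCoordinator`, their methods, and the status strings are all hypothetical, and SDK authentication and joining are collapsed into one call.

```python
from typing import Callable, Protocol


class SignService(Protocol):
    # Hypothetical client for the backend sign service.
    def fetch_token(self, meeting_number: str) -> str: ...


class SdkAdapter(Protocol):
    # Hypothetical wrapper; a real adapter would call MobileRTC here.
    def join(
        self, meeting_number: str, token: str, on_event: Callable[[str], None]
    ) -> None: ...


class MeetingCoordinator:
    def __init__(
        self, sign: SignService, sdk: SdkAdapter, render: Callable[[str], None]
    ) -> None:
        self._sign = sign
        self._sdk = sdk
        self._render = render
        self.status = "idle"  # Stands in for the local state store.

    def _store(self, status: str) -> None:
        # Record the new status first, then tell the UI to render it.
        self.status = status
        self._render(status)

    def join(self, meeting_number: str) -> None:
        """Handle the user's join intent."""
        self._store("signing")
        try:
            token = self._sign.fetch_token(meeting_number)
        except ConnectionError:
            # Without a token the SDK is never called.
            self._store("failed")
            return
        self._store("joining")
        # SDK events return through the same path as local updates.
        self._sdk.join(meeting_number, token, self._store)
```

Since the coordinator depends only on the two protocols, both can be replaced with fakes in unit tests.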

## Why This Split

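- Keeps security-critical logic (signing and role/token policy) server-side, out of the shipped app.
- Stabilizes delegate/event ordering by routing SDK callbacks through a single coordinator.
- Makes SDK upgrade drift easier to isolate, because API changes surface in the adapter layer first.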
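
To make the server-side point concrete, here is a minimal sketch of a backend that both picks the role and signs the token as an HS256 JWT. The token carries the claims `appKey`, `mn`, `role`, `iat`, `exp` and `tokenExp`; the function `issue_token` and the one-hour lifetime are this example's own.

```python
import base64
import hashlib
import hmac
import json

TOKEN_TTL_SECONDS = 3600  # Lifetime used in this example.


def b64url(raw: bytes) -> str:
    # JWT segments use URL-safe base64 without padding.
    return base64.urlsafe_b64encode(raw).rstrip(b"=").decode("ascii")


def issue_token(
    user_id: str,
    meeting_number: str,
    hosts: set,
    app_key: str,
    secret: bytes,
    now: int,
) -> str:
    """Hypothetical signer: the caller cannot choose its own role."""
    # Role values: 1 for host, 0 for participant.
    role = 1 if user_id in hosts else 0
    header = {"alg": "HS256", "typ": "JWT"}
    exp = now + TOKEN_TTL_SECONDS
    claims = {
        "appKey": app_key,
        "mn": meeting_number,
        "role": role,
        "iat": now,
        "exp": exp,
        "tokenExp": exp,
    }
    signing_input = ".".join(
        b64url(json.dumps(part, separators=(",", ":")).encode("utf-8"))
        for part in (header, claims)
    )
    # The secret is used only to sign; it is not embedded in the token.
    digest = hmac.new(secret, signing_input.encode("ascii"), hashlib.sha256).digest()
    return f"{signing_input}.{b64url(digest)}"
```

The app receives only the short-lived token, so editing the role on the device would invalidate the signature.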
