# iOS Lifecycle Workflow

## Core Sequence

1. App launch and permission strategy (camera and microphone access, plus optional preparation for screen sharing).
2. SDK initialization and auth callbacks.
3. Join/start decision branch (join a meeting as a participant, or start one as host).
4. In-meeting event wiring (audio, video, chat, share, and webinar events, as needed).
5. Background/foreground transitions and interruption recovery.
6. Leave/end and cleanup.
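
The sequence above can be modeled as a small state machine, so that out-of-order events (for example, a join request before auth completes) are rejected. This is a minimal sketch, not SDK code: `Phase`, `LifecycleEvent`, `MeetingEntry`, and `nextPhase` are hypothetical app-side names, and it assumes the app translates SDK callbacks and system notifications into these events.

```swift
// Hypothetical app-side types; none of these are Zoom SDK APIs.
enum MeetingEntry: Equatable { case join, start }

enum Phase: Equatable {
    case launched, permissionsResolved, authenticated
    case entering(MeetingEntry)
    case inMeeting, interrupted, cleanedUp
}

enum LifecycleEvent {
    case permissionsResolved, authSucceeded
    case entryRequested(MeetingEntry)
    case meetingEntered, interruptionBegan, interruptionEnded, meetingExited
}

/// Returns the next phase, or nil when the event is not valid in the current phase.
func nextPhase(from phase: Phase, on event: LifecycleEvent) -> Phase? {
    switch (phase, event) {
    case (.launched, .permissionsResolved):
        return .permissionsResolved
    case (.permissionsResolved, .authSucceeded):
        return .authenticated
    case (.authenticated, .entryRequested(let entry)):
        // Join/start branch: record which path was requested.
        return .entering(entry)
    case (.entering, .meetingEntered):
        return .inMeeting
    case (.inMeeting, .interruptionBegan):
        return .interrupted
    case (.interrupted, .interruptionEnded):
        return .inMeeting
    case (.entering, .meetingExited), (.inMeeting, .meetingExited), (.interrupted, .meetingExited):
        // Assumption: a failed entry or an exit during an interruption still needs cleanup.
        return .cleanedUp
    default:
        return nil
    }
}
```

Because the transition function is pure, it can be unit tested without the SDK, and a `nil` result is a convenient place to log unexpected callback ordering.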

## Failure Domains

- Expired or mismatched signature data.
- Mismatch between the user role and the host token in the start flow.
- App lifecycle interruptions (phone call, audio route change, or move to background).
- Incomplete delegate registration before meeting state transitions, which can cause callbacks to be missed.
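
The signature, role, and delegate failures can often be caught before calling join or start; interruptions can only be handled at runtime. A minimal preflight sketch follows. `EntryRequest`, its fields, `PreflightIssue`, and `preflight` are hypothetical names, not SDK APIs. The app supplies the signature's expiry.

```swift
import Foundation

// Hypothetical app-side types; none of these are Zoom SDK APIs.
enum PreflightIssue: Equatable {
    case signatureExpired
    case notHostRole, missingHostToken
    case missingDelegates([String])
}

struct EntryRequest {
    var isStart: Bool
    var isHostRole: Bool
    var hostToken: String?
    var signatureExpiry: Date
    var requiredDelegates: Set<String>
    var registeredDelegates: Set<String>
}

/// Collects every issue found; an empty result means no known blocker.
func preflight(_ request: EntryRequest, now: Date = Date()) -> [PreflightIssue] {
    var issues: [PreflightIssue] = []
    if request.signatureExpiry <= now { issues.append(.signatureExpired) }

    // Start flow: check for a host role and a non-empty host token.
    if request.isStart {
        if !request.isHostRole { issues.append(.notHostRole) }
        if (request.hostToken ?? "").isEmpty { issues.append(.missingHostToken) }
    }

    // Sort the missing names so the output is stable for logging.
    let missing = request.requiredDelegates.subtracting(request.registeredDelegates)
    if !missing.isEmpty { issues.append(.missingDelegates(missing.sorted())) }
    return issues
}
```

A clean preflight does not guarantee success: credentials can still be rejected remotely, so the auth and meeting error callbacks remain the source of truth.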
