# iOS Join/Start Pattern

## Join (attendee)

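1. Request a short-lived signature from the backend.
2. Initialize and authenticate the SDK, then confirm that the auth callback reports success before continuing.
3. Call join with the meeting number, passcode, and display name.
4. Observe meeting status and user/video events through delegates registered before the join call.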
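
The steps above can be sketched as follows. This is a minimal sketch of the ordering only, assuming you wrap the SDK and your backend behind thin adapters. `JoinRequest`, `MeetingEvent`, `JoinError`, `SignatureProvider`, `AttendeeMeetingClient`, and `joinMeeting` are hypothetical names, not Zoom SDK APIs.

```swift
import Foundation

// Assumption: every type below is a hypothetical wrapper, not a Zoom SDK type.
struct JoinRequest {
    let meetingNumber: String
    let passcode: String
    let displayName: String
}

enum MeetingEvent {
    case status(String)
    case userJoined(name: String)
    case videoChanged(name: String, isOn: Bool)
}

enum JoinError: Error { case authFailed }

/// Fetches a short-lived signature from your backend.
protocol SignatureProvider {
    func fetchSignature(completion: @escaping (Result<String, Error>) -> Void)
}

/// Adapter around the SDK; `onEvent` stands in for the SDK delegates.
protocol AttendeeMeetingClient: AnyObject {
    var onEvent: ((MeetingEvent) -> Void)? { get set }
    func authenticate(signature: String, completion: @escaping (Bool) -> Void)
    func join(_ request: JoinRequest)
}

func joinMeeting(_ request: JoinRequest,
                 signatures: SignatureProvider,
                 client: AttendeeMeetingClient,
                 onEvent: @escaping (MeetingEvent) -> Void,
                 onError: @escaping (Error) -> Void) {
    // Step 4 is wired up first so early status events are not missed.
    client.onEvent = onEvent

    // Step 1: request the signature.
    signatures.fetchSignature { result in
        switch result {
        case .failure(let error):
            onError(error)
        case .success(let signature):
            // Step 2: authenticate and wait for the callback.
            client.authenticate(signature: signature) { succeeded in
                guard succeeded else {
                    onError(JoinError.authFailed)
                    return
                }
                // Step 3: join only after auth reports success.
                client.join(request)
            }
        }
    }
}
```

Nesting the join call inside the auth completion means this code path cannot attempt a join after a failed or still-pending auth.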

## Start (host)

1. Request the host `ZAK` (Zoom Access Key) and a role-aware signature from the backend.
2. Call the start path, passing the `ZAK` as the host token.
3. Validate permissions for host-only features before showing their controls.
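
One way to express the host flow is sketched below, assuming the backend returns JSON with `zak` and `signature` fields and that the signature is used to authenticate the SDK before starting. That payload shape, `HostCredentials`, the `HostControl` cases, `HostMeetingClient`, and `startAsHost` are all hypothetical, not Zoom SDK APIs.

```swift
import Foundation

// Assumption: hypothetical backend payload; field names are illustrative.
struct HostCredentials: Decodable {
    let zak: String
    let signature: String
}

// Assumption: illustrative set of host-only controls.
enum HostControl: CaseIterable { case muteAll, lockMeeting, record }

/// Hypothetical adapter around the SDK's auth, start, and permission checks.
protocol HostMeetingClient: AnyObject {
    func authenticate(signature: String, completion: @escaping (Bool) -> Void)
    func start(meetingNumber: String, zak: String, completion: @escaping (Bool) -> Void)
    func isPermitted(_ control: HostControl) -> Bool
}

func startAsHost(meetingNumber: String,
                 backendResponse: Data,
                 client: HostMeetingClient,
                 showControls: @escaping ([HostControl]) -> Void) throws {
    // Step 1: decode the ZAK and signature; throws if either field is missing.
    let credentials = try JSONDecoder().decode(HostCredentials.self, from: backendResponse)

    client.authenticate(signature: credentials.signature) { authenticated in
        guard authenticated else {
            showControls([])
            return
        }
        // Step 2: start the meeting with the host token.
        client.start(meetingNumber: meetingNumber, zak: credentials.zak) { started in
            // Step 3: show only the controls the client reports as permitted.
            let visible = started ? HostControl.allCases.filter { client.isPermitted($0) } : []
            showControls(visible)
        }
    }
}
```

The sketch fails closed: if auth or start does not succeed, no host controls are shown.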

## Guardrails

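- Do not ship the SDK secret in the iOS app bundle; keep it on the backend that issues signatures.
- Register delegates before initiating a meeting transition (join or start) so early events are not missed.
- Persist only the minimal state needed to recover after the app is backgrounded.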
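
The delegate and persistence guardrails can be enforced in code. This is a minimal sketch, assuming the meeting number, display name, and role are enough to rebuild a session and that credentials are fetched again from the backend on recovery. `RecoveryState`, `MeetingRole`, `MeetingSession`, `MeetingSessionDelegate`, `SessionError`, and the storage key are hypothetical.

```swift
import Foundation

// Assumption: all names below are hypothetical, not Zoom SDK types.
enum MeetingRole: String, Codable { case attendee, host }

/// Deliberately excludes the passcode, signature, and ZAK.
struct RecoveryState: Codable, Equatable {
    let meetingNumber: String
    let displayName: String
    let role: MeetingRole
}

protocol MeetingSessionDelegate: AnyObject {
    func meetingStatusChanged(_ status: String)
}

enum SessionError: Error { case delegateNotRegistered }

final class MeetingSession {
    // Weak to avoid a retain cycle; the caller must keep the delegate alive.
    weak var delegate: MeetingSessionDelegate?
    private let defaults: UserDefaults
    private let key = "meeting.recoveryState" // Hypothetical storage key.

    init(defaults: UserDefaults = .standard) {
        self.defaults = defaults
    }

    /// Runs `transition` (a join or start call) only if a delegate is set,
    /// saving the recovery state first.
    func begin(_ state: RecoveryState, transition: () -> Void) throws {
        guard delegate != nil else { throw SessionError.delegateNotRegistered }
        let data = try JSONEncoder().encode(state)
        defaults.set(data, forKey: key)
        transition()
    }

    /// Returns the saved state, or nil if none exists or it cannot be decoded.
    func savedState() -> RecoveryState? {
        guard let data = defaults.data(forKey: key) else { return nil }
        return try? JSONDecoder().decode(RecoveryState.self, from: data)
    }

    /// Call when the meeting ends so stale state does not trigger a rejoin.
    func clearSavedState() {
        defaults.removeObject(forKey: key)
    }
}
```

`UserDefaults` is not meant for secrets, so if recovery requires the passcode, prompt for it again or store it in the Keychain instead.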
