# Meeting SDK iOS Guide

## Scope

This guide covers iOS Meeting SDK integration: initialization and authentication, default and custom UI, joining and starting meetings, and in-meeting features.

## Validation Snapshot

- Docs coverage includes setup/get-started, the default UI and custom UI feature tracks, PKCE/start/join/auth, and the FAQ/error-code pages.
- The API reference snapshot includes class/protocol maps, file references, and member lists.
- Local package checked: `zoom-sdk-ios-6.7.5.33005` with `MobileRTCSample` and Objective-C sample presenters.

## Practical Guidance

1. Get a stable join path working with the default UI first.
2. Add host-start and advanced features once that baseline is stable.
3. Move to custom UI only where the UX requires it.
4. Add explicit diagnostics for permissions and audio routing.
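Part of the permission diagnostics in step 4 can run before the app launches, because iOS terminates an app that accesses the camera or microphone without the matching usage description in `Info.plist`. Here is a minimal sketch of such a preflight check for the camera and microphone keys. `missing_usage_keys` and the sample plist are hypothetical and not part of the SDK.

```python
import plistlib

# iOS usage description keys for the camera and microphone.
EXPECTED_KEYS = ("NSCameraUsageDescription", "NSMicrophoneUsageDescription")


def missing_usage_keys(plist_bytes, expected=EXPECTED_KEYS):
    """Hypothetical helper: return expected keys that are absent or blank."""
    # plistlib auto-detects XML and binary plist formats.
    info = plistlib.loads(plist_bytes)
    return [key for key in expected if not str(info.get(key, "")).strip()]


# Hypothetical plist that declares camera access but omits the microphone.
sample = plistlib.dumps({"NSCameraUsageDescription": "Share video in meetings"})
print(missing_usage_keys(sample))  # ['NSMicrophoneUsageDescription']
```

Pointing the check at the `Info.plist` inside the built `.app` also catches keys that Xcode generates from build settings. It only verifies what the app declares: whether the user granted access, and which audio route is active (for example via `AVAudioSession`'s `currentRoute`), still has to be logged at runtime on a device.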
