# iOS Meeting SDK Environment Variables

| Variable | Required | Purpose | Where to find |
| --- | --- | --- | --- |
| `ZOOM_SDK_KEY` | Yes | SDK signing identity | Zoom Marketplace -> Meeting SDK app -> App Credentials |
| `ZOOM_SDK_SECRET` | Yes | Server-side signing secret | Zoom Marketplace -> Meeting SDK app -> App Credentials |
| `ZOOM_MEETING_NUMBER` | To join or start a meeting | Meeting identifier | Zoom invite / web portal / Meetings API |
| `ZOOM_MEETING_PASSWORD` | If the meeting has a passcode | Meeting passcode | Zoom invite details / Meetings API |
| `ZOOM_ROLE` | Yes | Signature role (`0` attendee, `1` host) | App business logic |
| `ZOOM_ZAK` | To start a meeting as host | Host authorization token (Zoom Access Key) | Zoom REST API token flow |
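
The `Required` column can be turned into a preflight check on the backend. This is a minimal sketch for a join or start request, assuming that `ZOOM_ROLE=1` means the host is starting the meeting and that empty values count as missing. `missing_variables` and `has_passcode` are hypothetical names, not part of the Zoom SDK.

```python
import os
from typing import List, Mapping

# Needed for any join or start request, per the table.
BASE_REQUIRED = (
    "ZOOM_SDK_KEY",
    "ZOOM_SDK_SECRET",
    "ZOOM_ROLE",
    "ZOOM_MEETING_NUMBER",
)


def missing_variables(env: Mapping[str, str], has_passcode: bool = False) -> List[str]:
    """Hypothetical helper: list required variables that are unset or empty."""
    role = env.get("ZOOM_ROLE")
    if role and role not in ("0", "1"):
        raise ValueError("ZOOM_ROLE must be 0 (attendee) or 1 (host)")

    required = list(BASE_REQUIRED)
    if has_passcode:
        # Conditional: only needed when the meeting has a passcode.
        required.append("ZOOM_MEETING_PASSWORD")
    if role == "1":
        # Assumption: the host role implies a host start, which needs a ZAK.
        required.append("ZOOM_ZAK")
    return [name for name in required if not env.get(name)]


if __name__ == "__main__":
    # Report variable names only, never their values.
    print(missing_variables(os.environ))
```

Returning names rather than values keeps the result safe to log.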

## Notes

- Keep secrets such as `ZOOM_SDK_SECRET` server-side only; never ship them in the iOS app bundle.
- In the app, consider holding only short-lived meeting tokens, and keep them in memory.
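
One way to follow both notes is to sign a short-lived token on the server and send only that token to the app. This is a minimal sketch that signs an HS256 JWT with the claims `appKey`, `mn`, `role`, `iat`, `exp` and `tokenExp` and a 2-hour lifetime; `sign_sdk_token` is a hypothetical helper.

```python
import base64
import hashlib
import hmac
import json
import time
from typing import Optional


def _b64url(data: bytes) -> str:
    """Base64url-encode without padding, as JWT segments require."""
    return base64.urlsafe_b64encode(data).rstrip(b"=").decode("ascii")


def sign_sdk_token(
    sdk_key: str,
    sdk_secret: str,
    meeting_number: str,
    role: int,
    ttl_seconds: int = 7200,  # 2 hours
    now: Optional[int] = None,
) -> str:
    """Hypothetical server-side helper that returns an HS256-signed JWT."""
    issued_at = int(time.time()) if now is None else now
    expires_at = issued_at + ttl_seconds
    header = {"alg": "HS256", "typ": "JWT"}
    payload = {
        "appKey": sdk_key,       # ZOOM_SDK_KEY
        "mn": meeting_number,    # ZOOM_MEETING_NUMBER
        "role": role,            # ZOOM_ROLE: 0 attendee, 1 host
        "iat": issued_at,
        "exp": expires_at,
        "tokenExp": expires_at,
    }
    signing_input = ".".join(
        _b64url(json.dumps(part, separators=(",", ":")).encode("utf-8"))
        for part in (header, payload)
    )
    # ZOOM_SDK_SECRET is used only as the HMAC key and is not placed in the token.
    signature = hmac.new(
        sdk_secret.encode("utf-8"), signing_input.encode("ascii"), hashlib.sha256
    ).digest()
    return f"{signing_input}.{_b64url(signature)}"
```

A JWT payload is encoded, not encrypted, so anyone holding the token can read its claims. The short expiry limits how long a leaked token stays usable.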
