# iOS Reference Map

## Sources

- Docs: https://developers.zoom.us/docs/meeting-sdk/ios/
- API Reference: https://marketplacefront.zoom.us/sdk/meeting/ios/annotated.html

## Crawl Coverage Snapshot

- Docs pages captured: `55`
- API reference pages captured: `643`

## Key API Entry Pages

- `annotated.md`
- `classes.md`
- `files.md`
- `hierarchy.md`
- `functions*` (all pages whose names start with `functions`)
- `globals*` (all pages whose names start with `globals`)
- `pages.md`
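
A crawl can be checked against this list before it is relied on. The minimal sketch below assumes the starred entries are shell-style globs and that the captured pages are available as bare file names. `missing_entry_pages` and the sample names (including `functions_func.md`) are hypothetical.

```python
from fnmatch import fnmatchcase

# Entry pages from the list above; assumption: "*" is a shell-style glob.
ENTRY_PATTERNS = [
    "annotated.md",
    "classes.md",
    "files.md",
    "hierarchy.md",
    "functions*",
    "globals*",
    "pages.md",
]


def missing_entry_pages(filenames):
    """Hypothetical helper: return the patterns that match no file name."""
    names = list(filenames)  # Materialize once so generators can be reused.
    return [
        pattern
        for pattern in ENTRY_PATTERNS
        if not any(fnmatchcase(name, pattern) for name in names)
    ]


# Hypothetical crawl listing that has no globals* page.
sample = [
    "annotated.md",
    "classes.md",
    "files.md",
    "functions_func.md",
    "hierarchy.md",
    "pages.md",
]
print(missing_entry_pages(sample))  # ['globals*']
```

`fnmatchcase` keeps matching case-sensitive on every platform, so the result does not depend on the machine running the check.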

## Notable API Surface Areas

- Objective-C category extensions on `MobileRTCMeetingService`
- Delegate architecture spread across many protocols
- Audio, video, share, and raw-data helpers
- Breakout room (BO), webinar, and AI Companion interfaces
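
One way to inventory the first two areas is to scan Objective-C header text for categories on `MobileRTCMeetingService` and for protocol definitions. This is a rough sketch, assuming you have the header text as a string and that declarations start at the beginning of a line. It uses regular expressions rather than a real parser, and `scan_header` and every `Example*` name are hypothetical, not SDK symbols.

```python
import re

# Matches "@interface MobileRTCMeetingService (Name)" and captures Name.
CATEGORY_RE = re.compile(
    r"^@interface\s+MobileRTCMeetingService\s*\(\s*(\w+)\s*\)", re.MULTILINE
)
# Matches protocol definitions; the lookahead skips forward declarations
# such as "@protocol Name;" or "@protocol A, B;".
PROTOCOL_RE = re.compile(r"^@protocol\s+(\w+)\b(?!\s*[;,])", re.MULTILINE)


def scan_header(text):
    """Hypothetical helper: return sorted (categories, protocols) in text."""
    categories = sorted(set(CATEGORY_RE.findall(text)))
    protocols = sorted(set(PROTOCOL_RE.findall(text)))
    return categories, protocols


# Hypothetical header text; the Example* names are not part of the SDK.
header = """\
@protocol ExampleForward;
@protocol ExampleDelegate <NSObject>
@end
@interface MobileRTCMeetingService (ExampleAudio)
@end
@interface MobileRTCMeetingService (ExampleShare)
@end
"""
print(scan_header(header))
# (['ExampleAudio', 'ExampleShare'], ['ExampleDelegate'])
```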

## Drift Signals to Watch

- Newly added AI Companion and smart summary handlers
- Methods moving from one category to another between releases
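
Both signals can be surfaced by diffing two snapshots of the API. The sketch below assumes each release has already been reduced to a `{category: [method names]}` mapping and that a method appears in only one category per release. `diff_releases` and all category and method names are hypothetical.

```python
def diff_releases(old, new):
    """Hypothetical helper: report added, removed, and moved methods."""
    # Invert to {method: category}; assumes one category per method.
    old_home = {m: cat for cat, methods in old.items() for m in methods}
    new_home = {m: cat for cat, methods in new.items() for m in methods}

    shared = sorted(old_home.keys() & new_home.keys())
    return {
        "added": sorted(new_home.keys() - old_home.keys()),
        "removed": sorted(old_home.keys() - new_home.keys()),
        # Present in both releases, but under a different category.
        "moved": {
            m: (old_home[m], new_home[m])
            for m in shared
            if old_home[m] != new_home[m]
        },
    }


# Hypothetical snapshots; none of these names come from the SDK.
release_a = {"ExampleCore": ["startThing", "stopThing", "oldThing"]}
release_b = {
    "ExampleCore": ["startThing"],
    "ExampleSummary": ["stopThing", "newSummaryHandler"],
}
report = diff_releases(release_a, release_b)
print(report["added"])    # ['newSummaryHandler']
print(report["removed"])  # ['oldThing']
print(report["moved"])    # {'stopThing': ('ExampleCore', 'ExampleSummary')}
```

Keying on the method name keeps a relocation in `moved` instead of reporting it as one removal plus one addition. A renamed method still shows up as a separate removal and addition.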
