# iOS Versioning and Compatibility

## Observed Versions

- Local SDK package: `v6.7.5.33005`
- Docs baseline: the iOS Meeting SDK docs tree as it stood when this crawl captured it.

## Compatibility Practices

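- Pin the exact SDK package release, including the full four-part version string.
- On every upgrade, re-verify that the category and protocol methods you depend on are still available.
- On every upgrade, re-test the background and audio-interruption flows.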
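
The first two practices can be automated as a pre-build check. This is a minimal sketch, assuming the SDK package ships Objective-C headers you can read as text. The helper names, the sample header, and every selector in it are hypothetical and are not Meeting SDK API. The regex is a simplified scan rather than a real Objective-C parser, so it misses cases such as methods that return block types.

```python
import re

# Pinned release, copied from "Observed Versions".
PINNED_VERSION = "v6.7.5.33005"

# Simplified match for "- (type)signature;" or "+ (type)signature;".
# Assumption: the return type contains no nested parentheses.
METHOD_RE = re.compile(r"^\s*[-+]\s*\([^)]*\)\s*([^;{]+);", re.MULTILINE)


def matches_pin(found, pinned=PINNED_VERSION):
    """Hypothetical helper: exact match, ignoring a leading 'v'."""
    return found.strip().lstrip("v") == pinned.lstrip("v")


def declared_selectors(header_text):
    """Hypothetical helper: collect selector names declared in header text."""
    selectors = set()
    for signature in METHOD_RE.findall(header_text):
        # Each "keyword:(type)" pair contributes one selector segment.
        keywords = re.findall(r"(\w+)\s*:\s*\(", signature)
        if keywords:
            selectors.add("".join(k + ":" for k in keywords))
        else:
            # No arguments: the selector is the first word of the signature.
            selectors.add(signature.split()[0])
    return selectors


def missing_selectors(required, header_text):
    """Return required selectors the header does not declare, sorted."""
    return sorted(set(required) - declared_selectors(header_text))


# Hypothetical header and selectors, for illustration only.
SAMPLE_HEADER = """
@protocol ExampleDelegate
- (void)onExampleReady;
- (void)onExampleError:(NSInteger)code message:(NSString *)text;
@end
"""
REQUIRED = ["onExampleReady", "onExampleError:message:", "onExampleEnded"]

print(matches_pin("6.7.5.33005"))                  # True
print(missing_selectors(REQUIRED, SAMPLE_HEADER))  # ['onExampleEnded']
```

A scan like this only confirms that a declaration exists. It says nothing about runtime behavior, so the background and audio-interruption flows still need their own re-test.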

## Contradiction/Drift Notes

- The package `README.md` points to the generic Meeting SDK docs root, while the iOS platform docs live at `/meeting-sdk/ios/`.
- The package changelog file contains only external links, so keep your own per-release notes on what changed for your integration.
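
One way to keep those per-release notes consistent is to generate them from the set of SDK methods seen before and after an upgrade. This is a sketch under assumptions: `render_delta`, the note layout, the method names, and the `<next-release>` placeholder are all hypothetical.

```python
def render_delta(old_version, new_version, old_api, new_api, retested):
    """Hypothetical helper: build a markdown delta note for one upgrade."""
    sections = [
        ("Removed", sorted(set(old_api) - set(new_api))),
        ("Added", sorted(set(new_api) - set(old_api))),
        ("Re-tested", list(retested)),
    ]
    lines = [f"## {old_version} -> {new_version}"]
    for title, items in sections:
        # Write "none" explicitly so an empty section is not mistaken for a skipped one.
        lines.append(f"- {title}: {', '.join(items) if items else 'none'}")
    return "\n".join(lines)


# Hypothetical method names; "<next-release>" is a placeholder, not a real version.
note = render_delta(
    "v6.7.5.33005",
    "<next-release>",
    old_api={"onExampleReady", "onExampleEnded"},
    new_api={"onExampleReady", "onExampleClosed"},
    retested=["background", "audio interruption"],
)
print(note)
```

Committing each note next to the version pin keeps the upgrade history in your own repository instead of behind an external link.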
