# iOS High-Level Scenarios

## Scenario 1: Telehealth client app

- Uses the attendee join flow with strict permission prompts.
- Uses waiting-room and status callbacks to guide the user through joining.
- Records app-level diagnostic events for support triage.
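
The join flow above can be modeled as a small state machine that gates on permissions, maps status changes to screens, and logs each step. This is a minimal sketch, assuming the required permissions are camera and microphone and that the app translates SDK callbacks into its own events. `JoinEvent`, `JoinScreen`, and `TelehealthJoinFlow` are hypothetical app-level names, not Zoom SDK APIs.

```swift
// Hypothetical app-level events; the app would translate SDK callbacks into these.
enum JoinEvent {
    case permissions(camera: Bool, microphone: Bool) // assumed permission set
    case enteredWaitingRoom
    case joined
    case failed(code: Int)
}

// Hypothetical screens shown to the attendee.
enum JoinScreen {
    case permissionPrompt, connecting, waitingRoom, inMeeting, error
}

struct TelehealthJoinFlow {
    private(set) var screen: JoinScreen = .permissionPrompt
    private(set) var diagnostics: [String] = []

    mutating func handle(_ event: JoinEvent) {
        switch (screen, event) {
        case (.permissionPrompt, .permissions(let camera, let microphone)):
            // Strict gate: leave the prompt only when both permissions are granted.
            if camera && microphone { screen = .connecting }
        case (.permissionPrompt, _):
            break // Ignore status events until permissions are granted.
        case (_, .permissions):
            break // A repeated permission result must not reset an active join.
        case (_, .enteredWaitingRoom):
            screen = .waitingRoom
        case (_, .joined):
            screen = .inMeeting
        case (_, .failed):
            screen = .error
        }
        // Record every event with the resulting screen for support triage.
        diagnostics.append("\(event) -> \(screen)")
    }
}
```

Because every event passes through one method, the diagnostic log also captures events that were ignored, which helps when reconstructing a failed join.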

## Scenario 2: Internal host app

- Uses the host start flow with a `ZAK` (Zoom Access Key) token.
- Enables moderator tools only after host privileges are confirmed.
- Applies policy checks for recording and participant management.
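
One way to combine the host confirmation and the policy checks is a single gate that every moderator action must pass. This is a minimal sketch, assuming the app learns the current role from an SDK callback and loads its policy from its own configuration. `ModeratorAction`, `HostPolicy`, and `ModeratorGate` are hypothetical names, not Zoom SDK APIs.

```swift
// Hypothetical moderator actions exposed by the app.
enum ModeratorAction {
    case startRecording, muteParticipant, removeParticipant
}

// Hypothetical organization policy, assumed to come from app configuration.
struct HostPolicy {
    let allowRecording: Bool
    let allowParticipantManagement: Bool
}

struct ModeratorGate {
    let policy: HostPolicy
    // Deny by default: nothing is enabled until the host role is confirmed.
    private(set) var hostConfirmed = false

    init(policy: HostPolicy) {
        self.policy = policy
    }

    // Assumed to be called whenever the SDK reports the user's current role.
    mutating func updateRole(isHost: Bool) {
        hostConfirmed = isHost
    }

    // An action needs both a confirmed host role and a matching policy allowance.
    func isAllowed(_ action: ModeratorAction) -> Bool {
        guard hostConfirmed else { return false }
        switch action {
        case .startRecording:
            return policy.allowRecording
        case .muteParticipant, .removeParticipant:
            return policy.allowParticipantManagement
        }
    }
}
```

Updating the role on every change, rather than once at start, means the tools are disabled again if the user stops being the host.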

## Scenario 3: Branded custom in-meeting experience

- Starts from a baseline that has parity with the default UI.
- Adds custom UI modules for selected controls and views.
- Maintains a fallback path for when advanced features regress after an SDK update.
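
The fallback path could be driven by an allowlist: a custom module is used only on SDK versions it has been verified against, and everything else gets the baseline. This is a minimal sketch under that assumption. `MeetingControl`, `UIVariant`, `UIModuleSelector`, and the per-version allowlist are hypothetical and are not part of the Zoom SDK.

```swift
// Hypothetical controls that the app may replace with branded modules.
enum MeetingControl {
    case toolbar, participantList, chat
}

enum UIVariant {
    case baseline // app UI with default UI parity
    case custom   // branded module
}

struct UIModuleSelector {
    // Assumed allowlist: SDK versions each custom module has been verified on.
    let verifiedVersions: [MeetingControl: Set<String>]
    // Controls forced back to baseline after a regression is found.
    private(set) var disabled: Set<MeetingControl> = []

    init(verifiedVersions: [MeetingControl: Set<String>]) {
        self.verifiedVersions = verifiedVersions
    }

    mutating func disable(_ control: MeetingControl) {
        disabled.insert(control)
    }

    // Use the custom module only if it is verified on this version and not disabled.
    func variant(for control: MeetingControl, sdkVersion: String) -> UIVariant {
        guard !disabled.contains(control),
              verifiedVersions[control]?.contains(sdkVersion) == true else {
            return .baseline
        }
        return .custom
    }
}
```

With this design an SDK update falls back to the baseline automatically until each module is re-verified, while `disable(_:)` covers regressions found after release.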
