# iOS Common Issues

## 1. Join/start fails with a generic error

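- Validate that the signature has not expired and that its role matches the flow (participant join or host start).
- Confirm that the passcode belongs to the meeting number being joined.
- Confirm that the host start flow supplies a valid `ZAK` (Zoom Access Key).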
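
A generic error does not say which input is wrong, so it can help to check the inputs offline first. The checks above can be sketched as a small preflight script, assuming the signature is a JWT with an `exp` claim (epoch seconds) and optional `role` (`0` participant, `1` host) and `mn` (meeting number) claims. Those claim names and values are assumptions to verify against your signature generator, and `preflight` is a hypothetical helper.

```python
import base64
import json
import time


def decode_jwt_payload(token):
    """Decode the JWT payload without verifying it (diagnostics only)."""
    segment = token.split(".")[1]
    segment += "=" * (-len(segment) % 4)  # restore stripped base64 padding
    return json.loads(base64.urlsafe_b64decode(segment))


def preflight(signature, meeting_number, as_host=False, zak=None, now=None):
    """Hypothetical helper: list likely causes of a join/start failure."""
    claims = decode_jwt_payload(signature)
    now = time.time() if now is None else now
    problems = []

    if claims.get("exp", 0) <= now:
        problems.append("signature expired or missing exp")

    # Assumption: role is 1 for host start and 0 for participant join.
    expected_role = 1 if as_host else 0
    if "role" in claims and claims["role"] != expected_role:
        problems.append("role does not match flow")

    # Assumption: mn holds the meeting number; compare digits only.
    digits = "".join(ch for ch in str(meeting_number) if ch.isdigit())
    if "mn" in claims and str(claims["mn"]) != digits:
        problems.append("meeting number does not match signature")

    if as_host and not zak:
        problems.append("host flow has no ZAK")
    return problems
```

An empty result only rules out these local mistakes. The sketch cannot confirm the passcode, and it checks that a `ZAK` is present, not that it is valid.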

## 2. Delegate callbacks missing or late

- Register delegates before invoking join/start, so early callbacks are not missed.
- Verify that lifecycle transitions do not deallocate the coordinator/service objects that receive callbacks.
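
Both failure modes above look the same from the app (no callback arrives), so a minimal model helps separate them. This sketch assumes the service holds its delegate weakly, which is the usual Cocoa convention but should be checked in the SDK headers. `FakeService` and `Coordinator` are hypothetical stand-ins, and CPython reference counting stands in for ARC.

```python
import weakref


class FakeService:
    """Hypothetical stand-in for a meeting service."""

    def __init__(self):
        self._delegate = None

    def set_delegate(self, delegate):
        # Assumption: the delegate is not retained by the service.
        self._delegate = weakref.ref(delegate)

    def join(self):
        delegate = self._delegate() if self._delegate else None
        if delegate is not None:  # otherwise the event is silently dropped
            delegate.on_state_change("connecting")


class Coordinator:
    """Hypothetical delegate that records the callbacks it receives."""

    def __init__(self, log):
        self.log = log

    def on_state_change(self, state):
        self.log.append(state)


def registered_late():
    log, service = [], FakeService()
    coordinator = Coordinator(log)
    service.join()  # fires before anyone is listening
    service.set_delegate(coordinator)
    return log


def deallocated_early():
    log, service = [], FakeService()
    service.set_delegate(Coordinator(log))  # no strong owner, freed at once
    service.join()
    return log


def registered_and_retained():
    log, service = [], FakeService()
    coordinator = Coordinator(log)  # strong reference outlives the join
    service.set_delegate(coordinator)
    service.join()
    return log
```

Only `registered_and_retained` records the callback. In an app, the equivalent fix is usually to keep the coordinator on an owner that outlives the meeting rather than on a screen that may be dismissed.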

## 3. Audio route or interruption issues

- Handle audio route changes (for example, a headset being connected or removed) explicitly.
- Re-sync meeting media state after an audio interruption ends or the app returns from the background.
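
One way to structure both steps above is to track the state the user asked for and compare it with the state observed after each event. This is a minimal sketch of that logic only: `MediaState`, its fields, the event names, and the policy of adopting the system's new route are all assumptions. On iOS, the events would typically come from `AVAudioSession.routeChangeNotification`, `AVAudioSession.interruptionNotification`, and `UIApplication.didBecomeActiveNotification`.

```python
from dataclasses import dataclass, fields, replace


@dataclass(frozen=True)
class MediaState:
    """Hypothetical snapshot of meeting media state."""

    audio_connected: bool
    muted: bool
    video_on: bool
    route: str


# Hypothetical event names; other events trigger no corrective action.
RESYNC_EVENTS = {"route_changed", "interruption_ended", "became_active"}


def handle_event(event, desired, actual):
    """Return the updated desired state and the (field, value) fixes to apply."""
    if event not in RESYNC_EVENTS:
        return desired, []
    if event == "route_changed":
        # Assumption: accept the route the system selected.
        desired = replace(desired, route=actual.route)
    fixes = [
        (field.name, getattr(desired, field.name))
        for field in fields(desired)
        if getattr(desired, field.name) != getattr(actual, field.name)
    ]
    return desired, fixes
```

Applying only the differences makes the handler safe to run repeatedly, which matters when several events arrive close together.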

## 4. Upgrade regressions

- Compare protocol and category method signatures against the prior SDK version.
- Re-test custom UI extensions first; they are usually the most likely to drift between versions.
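
The signature comparison above can be partly automated. This is a minimal sketch, assuming both SDK versions ship Objective-C `.h` headers; it uses a regular expression rather than a real parser, and all function names are hypothetical.

```python
import re
from pathlib import Path

COMMENT = re.compile(r"/\*.*?\*/|//[^\n]*", re.DOTALL)
# A declaration starts with - or + and runs to the next semicolon.
METHOD = re.compile(r"^[ \t]*[-+]\s*\([^;]*;", re.MULTILINE)


def method_signatures(header_text):
    """Return whitespace-normalized method declarations, ignoring comments."""
    code = COMMENT.sub("", header_text)
    return {" ".join(match.split()) for match in METHOD.findall(code)}


def diff_signatures(old_text, new_text):
    """Return (removed, added); a changed method appears in both lists."""
    old, new = method_signatures(old_text), method_signatures(new_text)
    return sorted(old - new), sorted(new - old)


def read_headers(directory):
    """Concatenate every header under a directory (assumption: .h files)."""
    paths = sorted(Path(directory).rglob("*.h"))
    return "\n".join(p.read_text(encoding="utf-8", errors="replace") for p in paths)
```

Call `diff_signatures(read_headers(old_dir), read_headers(new_dir))` and review the removed list first. A renamed optional delegate method may still compile in the app but will no longer be called. The sketch ignores properties and enums, and it does not track which protocol or category declares each method.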
