# Meeting SDK Linux 5-Minute Preflight Runbook

Run these checks before starting deep debugging.

## Skill Doc Standard Note

- The skill entrypoint is `SKILL.md`.
- This runbook is a recommended operational convention, not a required skill file.
- SDK/API names can drift between versions; validate current names against the official docs or `raw-docs/` before release.

## 1) Confirm Integration Surface

- Confirm this is a Meeting SDK embed path for Linux (not REST `join_url` only).
- Choose default/full UI first, then move to custom UI after stable join/start.
- Wrapper platforms (Web/React Native/Electron) require extra runtime and bridge checks.

## 2) Confirm Required Credentials

- Meeting SDK app credentials (Client ID/Secret).
- Backend-generated Meeting SDK signature/JWT.
- Meeting identifiers (`meetingNumber`, password) and ZAK for host start flows when needed.
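
A minimal sketch of backend signature generation, assuming an HS256-signed JWT. The claim names (`appKey`, `iat`, `exp`, `tokenExp`), the 30-second backdating, and the 2-hour lifetime are assumptions to validate against the current docs; `make_sdk_jwt` and `b64url` are hypothetical helpers.

```python
import base64
import hashlib
import hmac
import json
import time
from typing import Optional


def b64url(data: bytes) -> str:
    """Base64url-encode without padding, as JWT segments require."""
    return base64.urlsafe_b64encode(data).rstrip(b"=").decode("ascii")


def make_sdk_jwt(client_id: str, client_secret: str,
                 ttl_s: int = 7200, now: Optional[float] = None) -> str:
    """Hypothetical helper: build an HS256 JWT signed with the Client Secret."""
    # Assumption: backdate iat by 30 s to tolerate small clock skew.
    iat = int(time.time() if now is None else now) - 30
    header = {"alg": "HS256", "typ": "JWT"}
    # Assumption: claim names; check them against the current SDK docs.
    payload = {
        "appKey": client_id,
        "iat": iat,
        "exp": iat + ttl_s,
        "tokenExp": iat + ttl_s,
    }
    signing_input = ".".join(
        b64url(json.dumps(part, separators=(",", ":")).encode("utf-8"))
        for part in (header, payload)
    )
    signature = hmac.new(
        client_secret.encode("utf-8"), signing_input.encode("ascii"), hashlib.sha256
    ).digest()
    return f"{signing_input}.{b64url(signature)}"
```

Only the finished token goes to the Linux client; the Client Secret stays on the backend.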

## 3) Confirm Lifecycle Order

1. Initialize the SDK and register event handlers.
2. Authenticate the SDK session with the signature/JWT.
3. Join or start the meeting/webinar with role-appropriate credentials.
4. Handle in-meeting events and network/media state updates.
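
The ordering above can be enforced with a small guard that rejects skipped or repeated steps. This is a sketch only: `Stage` and `Lifecycle` are hypothetical names, not SDK types, and it assumes each step reports success through an SDK callback or return code.

```python
from enum import IntEnum


class Stage(IntEnum):
    """Hypothetical app-side stages mirroring the lifecycle order."""
    NEW = 0
    INITIALIZED = 1
    AUTHENTICATED = 2
    IN_MEETING = 3


class Lifecycle:
    """Hypothetical guard that only allows moving to the next stage."""

    def __init__(self) -> None:
        self.stage = Stage.NEW

    def advance(self, target: Stage) -> None:
        # Reject both skipped steps (join before auth) and repeated steps.
        if target != self.stage + 1:
            raise RuntimeError(f"cannot go from {self.stage.name} to {target.name}")
        self.stage = target


lifecycle = Lifecycle()
lifecycle.advance(Stage.INITIALIZED)    # after init succeeds
lifecycle.advance(Stage.AUTHENTICATED)  # after auth reports success
lifecycle.advance(Stage.IN_MEETING)     # after join/start completes
```

Call `advance` when a step is confirmed, not when the request is sent, so a join cannot race ahead of authentication.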

## 4) Confirm Event/State Handling

- Correlate meeting/session state changes with the participant's identity and role.
- Handle reconnect and waiting-room transitions explicitly.
- Keep callback, promise, and event handlers idempotent so a repeated event does not trigger a duplicate action.
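
One way to keep handlers idempotent is to act only when a participant's role or state actually changes. A minimal sketch, assuming events can be reduced to a meeting ID, user ID, role, and state; `StateTracker` and the state strings are hypothetical, not SDK identifiers.

```python
from typing import Callable, Dict, Tuple

Key = Tuple[str, str]    # (meeting_id, user_id)
Value = Tuple[str, str]  # (role, state)


class StateTracker:
    """Hypothetical helper: forwards only real changes per participant."""

    def __init__(self, on_change: Callable[[Key, Value], None]) -> None:
        self._last: Dict[Key, Value] = {}
        self._on_change = on_change

    def handle(self, meeting_id: str, user_id: str, role: str, state: str) -> bool:
        key, value = (meeting_id, user_id), (role, state)
        if self._last.get(key) == value:
            return False  # same role and state as last time: ignore
        self._last[key] = value
        self._on_change(key, value)
        return True


seen = []
tracker = StateTracker(lambda key, value: seen.append(value[1]))
# Assumption: illustrative state names, including one duplicate event.
for state in ["waiting_room", "in_meeting", "in_meeting", "reconnecting", "in_meeting"]:
    tracker.handle("m1", "u1", "attendee", state)
print(seen)  # ['waiting_room', 'in_meeting', 'reconnecting', 'in_meeting']
```

The duplicate `in_meeting` event is dropped, while the return from `reconnecting` still fires because it is a real transition.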

## 5) Confirm Cleanup + Upgrade Posture

- Leave the meeting and release SDK resources cleanly.
- Remove listeners and subscriptions during component/app teardown.
- Re-check the quarterly minimum-version enforcement windows before shipping an update.
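
A minimal sketch of teardown that undoes each setup step in reverse order, even when a later step fails. `FakeSdk`, its method names, and `meeting_session` are hypothetical stand-ins for the real SDK calls.

```python
from contextlib import ExitStack, contextmanager


class FakeSdk:
    """Hypothetical stub that records calls instead of talking to Zoom."""

    def __init__(self) -> None:
        self.calls = []

    def init(self): self.calls.append("init")
    def add_listener(self, listener): self.calls.append("add_listener")
    def authenticate(self): self.calls.append("authenticate")
    def join(self): self.calls.append("join")
    def leave(self): self.calls.append("leave")
    def remove_listener(self, listener): self.calls.append("remove_listener")
    def release(self): self.calls.append("release")


@contextmanager
def meeting_session(sdk, listener):
    """Hypothetical helper: registers each undo step right after its setup step."""
    with ExitStack() as stack:
        sdk.init()
        stack.callback(sdk.release)
        sdk.add_listener(listener)
        stack.callback(sdk.remove_listener, listener)
        sdk.authenticate()
        sdk.join()
        stack.callback(sdk.leave)
        yield sdk  # ExitStack runs callbacks last-in, first-out on exit


sdk = FakeSdk()
with meeting_session(sdk, listener=print):
    pass  # in-meeting work goes here
print(sdk.calls[-3:])  # ['leave', 'remove_listener', 'release']
```

If `join` raises, `leave` is never registered, so only the listener and SDK resources are cleaned up.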

## 6) Quick Probes

- Init/auth succeeds before join/start attempt.
- Join/start flow completes once on target platform without stale state.
- Core media controls (audio/video/share) respond to expected events.
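
These probes depend on each other, so it can help to run them in order and stop at the first failure. A minimal sketch, assuming each probe is wrapped as a function returning a boolean; `run_probes` and the probe names are hypothetical.

```python
from typing import Callable, List, Optional, Tuple


def run_probes(probes: List[Tuple[str, Callable[[], bool]]]) -> Optional[str]:
    """Hypothetical helper: return the first failing probe, or None if all pass."""
    for name, probe in probes:
        try:
            if not probe():
                return name
        except Exception as exc:  # treat a crash as a failure and keep the reason
            return f"{name}: {exc}"
    return None


# Assumption: placeholder results; replace each lambda with a real check.
first_failure = run_probes([
    ("init_auth", lambda: True),
    ("join_start", lambda: False),
    ("media_controls", lambda: True),
])
print(first_failure)  # join_start
```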

## 7) Fast Decision Tree

- 401/signature errors -> check the backend signature claims, clock skew, and app credential mismatches.
- UI loads but cannot join -> check for a wrong role, ZAK, or password field, or invalid meeting data.
- Inconsistent event behavior -> check for listeners attached more than once or detached too early.
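
For the 401/signature branch, decoding the token on the backend can separate the likely causes. A minimal sketch, assuming an HS256 JWT with `appKey`, `iat`, and `exp` claims (names to validate against the current docs); `triage_jwt` and `b64url_decode` are hypothetical helpers.

```python
import base64
import hashlib
import hmac
import json
import time
from typing import List, Optional


def b64url_decode(segment: str) -> bytes:
    """Restore stripped padding, then base64url-decode."""
    return base64.urlsafe_b64decode(segment + "=" * (-len(segment) % 4))


def triage_jwt(token: str, client_id: str, client_secret: str,
               now: Optional[float] = None) -> List[str]:
    """Hypothetical helper: list local reasons a token could be rejected."""
    now = time.time() if now is None else now
    header_b64, payload_b64, signature_b64 = token.split(".")
    claims = json.loads(b64url_decode(payload_b64))
    problems = []

    # Assumption: HS256, so recompute the HMAC with the Client Secret.
    expected = hmac.new(
        client_secret.encode("utf-8"),
        f"{header_b64}.{payload_b64}".encode("ascii"),
        hashlib.sha256,
    ).digest()
    if not hmac.compare_digest(expected, b64url_decode(signature_b64)):
        problems.append("signature mismatch")

    # Assumption: claim names appKey, iat, and exp.
    if claims.get("appKey") != client_id:
        problems.append("client ID mismatch")
    if "iat" not in claims or "exp" not in claims:
        problems.append("missing iat/exp")
    elif claims["iat"] > now:
        problems.append("issued in the future (clock skew)")
    elif claims["exp"] <= now:
        problems.append("expired")
    return problems
```

An empty list only rules out these local causes; the server may still reject the token for other reasons.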

## 8) Source Checkpoints

### Official docs

- https://developers.zoom.us/docs/meeting-sdk/linux/
- https://marketplacefront.zoom.us/sdk/meeting/linux/

### Raw docs in repo

- `raw-docs/developers.zoom.us/docs/meeting-sdk/linux/`
- `raw-docs/marketplacefront.zoom.us/sdk/meeting-sdk/linux/`
