---
name: meeting-sdk/linux
description: "Zoom Meeting SDK for Linux - C++ headless meeting bots with raw audio/video access, transcription, recording, and AI integration for server-side automation"
user-invocable: false
triggers:
  - "linux meeting bot"
  - "headless zoom bot"
  - "meeting sdk linux"
  - "zoom raw recording linux"
  - "meeting transcription bot"
  - "zoom docker bot"
  - "pulseaudio zoom"
  - "meeting sdk raw data"
---

# Zoom Meeting SDK - Linux Development

Expert guidance for building headless meeting bots with the Zoom Meeting SDK on Linux. This SDK enables server-side meeting participation, raw media capture, transcription, and AI-powered meeting automation.

## How to Build a Meeting Bot That Automatically Joins and Records

Use this skill when a visible bot must join a real Zoom meeting and then either:
- record raw media itself
- trigger a Zoom-managed cloud-recording workflow after joining

Skill chain:
- primary: `meeting-sdk/linux`
- add `zoom-rest-api` for OBF/ZAK lookup, scheduling, or cloud-recording settings
- add `zoom-webhooks` when post-meeting cloud recording retrieval is required

Minimal raw-recording flow:

```cpp
JoinParam join_param;
join_param.userType = SDK_UT_WITHOUT_LOGIN;
auto& params = join_param.param.withoutloginuserJoin;
params.meetingNumber = meeting_number;
params.userName = "Recording Bot";
params.psw = meeting_password.c_str();
params.app_privilege_token = obf_token.c_str();

SDKError join_err = meeting_service->Join(join_param);
if (join_err != SDKERR_SUCCESS) {
    throw std::runtime_error("join_failed");
}

// In MEETING_STATUS_INMEETING callback:
auto* record_ctrl = meeting_service->GetMeetingRecordingController();
if (!record_ctrl) {
    throw std::runtime_error("recording_controller_unavailable");
}

if (record_ctrl->CanStartRawRecording() != SDKERR_SUCCESS) {
    throw std::runtime_error("raw_recording_not_permitted");
}

SDKError record_err = record_ctrl->StartRawRecording();
if (record_err != SDKERR_SUCCESS) {
    throw std::runtime_error("start_raw_recording_failed");
}

GetAudioRawdataHelper()->subscribe(new MyAudioDelegate());
```

Use **raw recording** when the bot must own PCM/YUV media or feed an AI pipeline directly.  
Use **cloud recording + webhooks** when the requirement is Zoom-managed MP4/M4A/transcript assets after the meeting.

**Official Documentation**: https://developers.zoom.us/docs/meeting-sdk/linux/  
**API Reference**: https://marketplacefront.zoom.us/sdk/meeting/linux/  
**Sample Repository (Raw Recording)**: https://github.com/zoom/meetingsdk-linux-raw-recording-sample  
**Sample Repository (Headless)**: https://github.com/zoom/meetingsdk-headless-linux-sample

## Quick Links

**New to Meeting SDK Linux? Follow this path:**

1. **[linux.md](linux.md)** - Quick start guide with complete workflow
2. **[concepts/high-level-scenarios.md](concepts/high-level-scenarios.md)** - Production bot architectures
3. **[meeting-sdk-bot.md](meeting-sdk-bot.md)** - Resilient bot with retry logic
4. **[references/linux-reference.md](references/linux-reference.md)** - Dependencies, Docker, CMake

**Common Use Cases:**
- **Transcription Bot** → [high-level-scenarios.md#scenario-1-transcription-bot](concepts/high-level-scenarios.md#scenario-1-transcription-bot)
- **Recording Bot** → [high-level-scenarios.md#scenario-2-recording-bot](concepts/high-level-scenarios.md#scenario-2-recording-bot)
- **AI Meeting Assistant** → [high-level-scenarios.md#scenario-3-ai-meeting-assistant](concepts/high-level-scenarios.md#scenario-3-ai-meeting-assistant)
- **Quality Monitoring** → [high-level-scenarios.md#scenario-4-monitoring-quality-bot](concepts/high-level-scenarios.md#scenario-4-monitoring-quality-bot)
- **Auto-Join + Recording Bot** → [meeting-sdk-bot.md](meeting-sdk-bot.md) for raw recording orchestration, retry, and cloud-recording handoff

**Having issues?**
- Docker audio issues → [references/linux-reference.md#pulseaudio-setup](references/linux-reference.md#pulseaudio-setup)
- Raw recording permission denied → [meeting-sdk-bot.md#raw-recording-permission-denied](meeting-sdk-bot.md#raw-recording-permission-denied)
- Build errors → [references/linux-reference.md#troubleshooting](references/linux-reference.md#troubleshooting)

## Routing Rule for Bots

If the user asks to build a bot that **automatically joins a Zoom meeting and records it**, start with
[meeting-sdk-bot.md](meeting-sdk-bot.md).

- Use **Meeting SDK Linux** for the visible participant, join flow, and raw recording control.
- Chain **zoom-rest-api** when the bot must fetch OBF/ZAK tokens, schedule meetings, or enable account-side recording settings.
- Chain **zoom-webhooks** when the requirement is Zoom cloud recording retrieval after meeting end.
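
The routing rule above reduces to two independent checks on top of a fixed primary skill. A minimal sketch, where `BotRequirements` and `skill_chain` are hypothetical names rather than SDK types:

```cpp
#include <string>
#include <vector>

// Hypothetical summary of the user's request (not an SDK type).
struct BotRequirements {
    bool needs_rest_api;         // OBF/ZAK lookup, scheduling, or recording settings
    bool needs_cloud_recording;  // Zoom-managed assets retrieved after the meeting
};

// Hypothetical helper: returns the skills to chain, primary skill first.
std::vector<std::string> skill_chain(const BotRequirements& req) {
    std::vector<std::string> chain;
    chain.push_back("meeting-sdk/linux");  // always handles join and raw recording
    if (req.needs_rest_api) chain.push_back("zoom-rest-api");
    if (req.needs_cloud_recording) chain.push_back("zoom-webhooks");
    return chain;
}
```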

## SDK Overview

The Zoom Meeting SDK for Linux is a **C++ library optimized for headless server environments**:
- **Headless Operation**: No GUI required, so it can run in Docker containers and on cloud servers
- **Raw Data Access**: YUV420 video, PCM audio at 32kHz
- **GLib Event Loop**: Async event handling for callbacks
- **Docker-Ready**: Pre-configured Dockerfiles for CentOS/Ubuntu
- **PulseAudio Integration**: Virtual audio devices for headless environments
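
Raw media is uncompressed, so it helps to estimate disk and queue budgets up front. A minimal sketch, assuming 16-bit PCM samples and 8-bit YUV420 planes without row padding (confirm both against the buffers your SDK version delivers); the helper names are hypothetical:

```cpp
#include <cstddef>

constexpr std::size_t kSampleRateHz = 32000;  // PCM rate listed above
constexpr std::size_t kBytesPerSample = 2;    // assumption: 16-bit samples

// Hypothetical helper: bytes of PCM audio produced per second.
constexpr std::size_t pcm_bytes_per_second(std::size_t channels) {
    return kSampleRateHz * kBytesPerSample * channels;
}

// Hypothetical helper: one full-size Y plane plus two half-width, half-height
// chroma planes (assumption: 8-bit samples, no row padding).
constexpr std::size_t yuv420_frame_bytes(std::size_t width, std::size_t height) {
    return width * height + 2 * (((width + 1) / 2) * ((height + 1) / 2));
}
```

Under these assumptions, mono audio costs 64,000 bytes per second, while a single 1280x720 frame is 1,382,400 bytes. At an assumed 30 fps, video alone is about 41.5 MB per second.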

### Key Differences from Video SDK

| Feature | Meeting SDK (Linux) | Video SDK |
|---------|-------------------|-----------|
| **Primary Use** | Join existing meetings as bot | Host custom video sessions |
| **Visibility** | Visible participant | Session participant |
| **UI** | Headless (no UI) | Optional custom UI |
| **Authentication** | JWT + OBF/ZAK for external meetings | JWT only |
| **Recording Control** | `StartRawRecording()` required | Direct raw data access |
| **Platform** | Linux only | Windows, macOS, iOS, Android |

## Prerequisites

### System Requirements
- **OS**: Ubuntu 22+, CentOS 8/9, Oracle Linux 8
- **Architecture**: x86_64
- **Compiler**: gcc/g++ with C++11 support
- **Build Tools**: cmake 3.16+

### Development Dependencies
```bash
# Ubuntu
apt-get install -y build-essential cmake \
    libx11-xcb1 libxcb-xfixes0 libxcb-shape0 libxcb-shm0 \
    libxcb-randr0 libxcb-image0 libxcb-keysyms1 libxcb-xtest0 \
    libglib2.0-dev libcurl4-openssl-dev pulseaudio

# CentOS
yum install -y cmake gcc gcc-c++ \
    libxcb-devel xcb-util-image xcb-util-keysyms \
    glib2-devel libcurl-devel pulseaudio
```

### Required Credentials
1. **Zoom Meeting SDK App** (Client ID & Secret) → [Create at Marketplace](https://marketplace.zoom.us/)
2. **SDK JWT** → Sign with the Client ID/Secret; see [SDK JWT generation](../references/authorization.md)
3. **For External Meetings**: OBF token OR ZAK token → [Get via REST API](../references/bot-authentication.md)
4. **For Raw Recording**: Meeting Recording Token (optional) → [Get via API](https://developers.zoom.us/docs/meeting-sdk/apis/#operation/meetingLocalRecordingJoinToken)
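
The SDK JWT is a standard `header.payload.signature` token. A minimal sketch of how it is assembled, using HS256 and the claim names `sdkKey`, `mn`, `role`, `iat`, `exp`, and `tokenExp` (as in [../references/bot-authentication.md](../references/bot-authentication.md)). `make_sdk_jwt` is a hypothetical helper, and the HMAC-SHA256 function is injected so that it can come from a vetted crypto library:

```cpp
#include <cstdint>
#include <functional>
#include <string>

// Unpadded base64url encoding, as used for JWT segments.
std::string base64url(const std::string& in) {
    static const char kAlphabet[] =
        "ABCDEFGHIJKLMNOPQRSTUVWXYZabcdefghijklmnopqrstuvwxyz0123456789-_";
    std::string out;
    std::uint32_t buffer = 0;
    int bits = 0;
    for (unsigned char c : in) {
        buffer = (buffer << 8) | c;
        bits += 8;
        while (bits >= 6) {
            bits -= 6;
            out.push_back(kAlphabet[(buffer >> bits) & 0x3F]);
        }
    }
    // Zero-fill the last partial 6-bit group.
    if (bits > 0) out.push_back(kAlphabet[(buffer << (6 - bits)) & 0x3F]);
    return out;
}

// Takes (key, message) and returns the raw HMAC-SHA256 digest bytes.
using HmacSha256 =
    std::function<std::string(const std::string&, const std::string&)>;

// Hypothetical helper. Expects a client_id and meeting_number that need no
// JSON escaping. role: 0 = participant, 1 = host. Times are Unix seconds.
std::string make_sdk_jwt(const std::string& client_id,
                         const std::string& client_secret,
                         const std::string& meeting_number, int role,
                         long long now, long long ttl_seconds,
                         const HmacSha256& hmac) {
    const std::string exp = std::to_string(now + ttl_seconds);
    const std::string header = "{\"alg\":\"HS256\",\"typ\":\"JWT\"}";
    const std::string payload = "{\"sdkKey\":\"" + client_id +
        "\",\"mn\":\"" + meeting_number +
        "\",\"role\":" + std::to_string(role) +
        ",\"iat\":" + std::to_string(now) +
        ",\"exp\":" + exp + ",\"tokenExp\":" + exp + "}";
    const std::string signing_input = base64url(header) + "." + base64url(payload);
    return signing_input + "." + base64url(hmac(client_secret, signing_input));
}
```

Keep the Client Secret out of the container image; pass it in at runtime or mint the token on a separate backend.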

## Quick Start

### 1. Download & Extract SDK

```bash
# Download from https://marketplace.zoom.us/
tar xzf zoom-meeting-sdk-linux_x86_64-{version}.tar

# Organize files
mkdir -p demo/include/h demo/lib/zoom_meeting_sdk
cp -r h/* demo/include/h/
cp lib*.so demo/lib/zoom_meeting_sdk/
cp -r qt_libs demo/lib/zoom_meeting_sdk/
cp translation.json demo/lib/zoom_meeting_sdk/json/

# Create required symlink
cd demo/lib/zoom_meeting_sdk && ln -s libmeetingsdk.so libmeetingsdk.so.1
```
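
A missing file in this layout is easier to diagnose from a preflight check than from a loader error. A minimal sketch, assuming the `demo/` layout created above; `missing_sdk_files` is a hypothetical helper:

```cpp
#include <string>
#include <vector>
#include <unistd.h>

// Hypothetical helper: returns the expected paths that are absent under root.
std::vector<std::string> missing_sdk_files(const std::string& root) {
    // Assumption: the layout produced by the copy commands above.
    static const char* const kExpected[] = {
        "include/h/zoom_sdk.h",
        "lib/zoom_meeting_sdk/libmeetingsdk.so",
        "lib/zoom_meeting_sdk/libmeetingsdk.so.1",
        "lib/zoom_meeting_sdk/qt_libs",
        "lib/zoom_meeting_sdk/json/translation.json",
    };
    std::vector<std::string> missing;
    for (const char* rel : kExpected) {
        const std::string path = root + "/" + rel;
        // access() follows symlinks, so a dangling .so.1 link counts as missing.
        if (access(path.c_str(), F_OK) != 0) missing.push_back(path);
    }
    return missing;
}
```

Call `missing_sdk_files("demo")` from a small check tool or CI step and fail if the result is non-empty.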

### 2. Initialize & Auth

```cpp
#include "zoom_sdk.h"

USING_ZOOM_SDK_NAMESPACE

// Initialize SDK
InitParam init_params;
init_params.strWebDomain = "https://zoom.us";
init_params.enableLogByDefault = true;
init_params.rawdataOpts.audioRawDataMemoryMode = ZoomSDKRawDataMemoryModeHeap;
InitSDK(init_params);

// Authenticate with JWT
AuthContext auth_ctx;
auth_ctx.jwt_token = your_jwt_token;
CreateAuthService(&auth_service);
auth_service->SDKAuth(auth_ctx);
```

### 3. Join Meeting

```cpp
// In onAuthenticationReturn callback
void onAuthenticationReturn(AuthResult ret) {
    if (ret == AUTHRET_SUCCESS) {
        JoinParam join_param;
        join_param.userType = SDK_UT_WITHOUT_LOGIN;
        
        auto& params = join_param.param.withoutloginuserJoin;
        params.meetingNumber = 1234567890;
        params.userName = "Bot";
        params.psw = "password";
        params.isVideoOff = true;
        params.isAudioOff = false;
        
        meeting_service->Join(join_param);
    }
}
```
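
`meetingNumber` is numeric, while meeting IDs copied from invitations usually contain spaces. A minimal sketch of normalizing that input, assuming IDs of 9 to 11 digits; `parse_meeting_number` is a hypothetical helper:

```cpp
#include <cstdint>
#include <string>

// Hypothetical helper: strips spaces and dashes, then parses the digits.
// Returns false and leaves out unchanged when the input is not a plausible ID.
bool parse_meeting_number(const std::string& text, std::uint64_t& out) {
    std::uint64_t value = 0;
    int digits = 0;
    for (char c : text) {
        if (c == ' ' || c == '-') continue;
        if (c < '0' || c > '9') return false;
        if (++digits > 11) return false;  // assumption: at most 11 digits
        value = value * 10 + static_cast<std::uint64_t>(c - '0');
    }
    if (digits < 9) return false;  // assumption: at least 9 digits
    out = value;
    return true;
}
```

A 64-bit type matters here because an 11-digit ID does not fit in 32 bits.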

### 4. Access Raw Data

```cpp
// In onMeetingStatusChanged callback
void onMeetingStatusChanged(MeetingStatus status, int iResult) {
    if (status == MEETING_STATUS_INMEETING) {
        auto* record_ctrl = meeting_service->GetMeetingRecordingController();
        
        // Start raw recording (enables raw data access)
        if (record_ctrl->CanStartRawRecording() == SDKERR_SUCCESS) {
            record_ctrl->StartRawRecording();
            
            // Subscribe to audio
            auto* audio_helper = GetAudioRawdataHelper();
            audio_helper->subscribe(new MyAudioDelegate());
            
            // Subscribe to video
            IZoomSDKRenderer* video_renderer;
            createRenderer(&video_renderer, new MyVideoDelegate());
            video_renderer->setRawDataResolution(ZoomSDKResolution_720P);
            video_renderer->subscribe(user_id, RAW_DATA_TYPE_VIDEO);
        }
    }
}
```
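
The audio delegate receives headerless PCM, which most players and tools cannot open directly. A minimal sketch that builds a canonical 44-byte WAV header, assuming 16-bit little-endian samples and mono audio by default; `put_le` and `wav_header` are hypothetical helpers:

```cpp
#include <cstdint>
#include <string>

// Hypothetical helper: appends the low `bytes` bytes of value, little-endian.
static void put_le(std::string& out, std::uint32_t value, int bytes) {
    for (int i = 0; i < bytes; ++i) {
        out.push_back(static_cast<char>((value >> (8 * i)) & 0xFF));
    }
}

// Hypothetical helper: RIFF/WAVE header for data_bytes of PCM audio.
std::string wav_header(std::uint32_t data_bytes,
                       std::uint32_t sample_rate = 32000,
                       std::uint16_t channels = 1) {  // assumption: mono
    const std::uint32_t bits = 16;                    // assumption: 16-bit samples
    const std::uint32_t block_align = channels * bits / 8;
    std::string h = "RIFF";
    put_le(h, 36 + data_bytes, 4);            // file size minus the first 8 bytes
    h += "WAVEfmt ";
    put_le(h, 16, 4);                         // fmt chunk size
    put_le(h, 1, 2);                          // format 1 = integer PCM
    put_le(h, channels, 2);
    put_le(h, sample_rate, 4);
    put_le(h, sample_rate * block_align, 4);  // bytes per second
    put_le(h, block_align, 2);
    put_le(h, bits, 2);
    h += "data";
    put_le(h, data_bytes, 4);
    return h;
}
```

Since the final length is unknown while recording, write `wav_header(0)` first, append PCM as it arrives, then seek back and overwrite the header with the real byte count.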

## Key Features

| Feature | Description |
|---------|-------------|
| **Headless Operation** | Runs without a GUI in Docker and server deployments |
| **Raw Audio (PCM)** | Capture mixed or per-user audio at 32kHz |
| **Raw Video (YUV420)** | Capture video frames in contiguous planar format |
| **GLib Event Loop** | Async callback handling |
| **Docker Support** | Sample Dockerfiles for CentOS/Ubuntu |
| **PulseAudio Virtual Devices** | Audio in headless environments |
| **Breakout Rooms** | Programmatic breakout room management |
| **Chat** | Send/receive in-meeting chat |
| **Recording Control** | Local, cloud, and raw recording |
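
"Contiguous planar" means the Y, U, and V planes follow one another in a single buffer, with each chroma sample shared by a 2x2 block of pixels. A minimal sketch of addressing one pixel, assuming I420 order (Y, then U, then V) and no row padding; `YuvPixel` and `pixel_at` are hypothetical names:

```cpp
#include <cstddef>
#include <cstdint>

// Hypothetical value type for one pixel.
struct YuvPixel {
    std::uint8_t y, u, v;
};

// Assumptions: I420 plane order, no row padding, x < width, y < height.
YuvPixel pixel_at(const std::uint8_t* frame, std::size_t width,
                  std::size_t height, std::size_t x, std::size_t y) {
    const std::size_t chroma_width = (width + 1) / 2;
    const std::size_t chroma_height = (height + 1) / 2;
    const std::uint8_t* u_plane = frame + width * height;
    const std::uint8_t* v_plane = u_plane + chroma_width * chroma_height;
    // Each 2x2 block of luma samples maps to one chroma sample.
    const std::size_t c = (y / 2) * chroma_width + (x / 2);
    return YuvPixel{frame[y * width + x], u_plane[c], v_plane[c]};
}
```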

## Critical Gotchas & Best Practices

### ⚠️ CRITICAL: PulseAudio for Docker/Headless

**The #1 issue for raw audio in Docker:**

Raw audio requires a running PulseAudio server and a `~/.config/zoomus.conf` file, even in headless environments.

**Solution**:
```bash
# Install PulseAudio
apt-get install -y pulseaudio pulseaudio-utils

# Create config file
mkdir -p ~/.config
cat > ~/.config/zoomus.conf << EOF
[General]
system.audio.type=default
EOF

# Start PulseAudio with virtual devices
pulseaudio --start --exit-idle-time=-1
pactl load-module module-null-sink sink_name=virtual_speaker
pactl load-module module-null-sink sink_name=virtual_mic
```

See: [references/linux-reference.md#pulseaudio-setup](references/linux-reference.md#pulseaudio-setup)
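
The bot can check for this config at startup instead of joining and recording silence. A minimal sketch, assuming the exact `[General]` section and key written by the commands above (no extra whitespace); both function names are hypothetical:

```cpp
#include <cstdlib>
#include <fstream>
#include <istream>
#include <string>

// Hypothetical helper: true if [General] contains system.audio.type=default.
// Assumption: the line is written exactly as in the setup commands.
bool has_default_audio(std::istream& conf) {
    std::string line;
    bool in_general = false;
    while (std::getline(conf, line)) {
        if (!line.empty() && line.back() == '\r') line.pop_back();  // tolerate CRLF
        if (!line.empty() && line.front() == '[') {
            in_general = (line == "[General]");
        } else if (in_general && line == "system.audio.type=default") {
            return true;
        }
    }
    return false;
}

// Hypothetical helper: checks ~/.config/zoomus.conf for the current user.
bool zoomus_conf_ready() {
    const char* home = std::getenv("HOME");
    if (!home) return false;
    std::ifstream conf(std::string(home) + "/.config/zoomus.conf");
    return conf.is_open() && has_default_audio(conf);
}
```

The path depends on `HOME`, so create the file for the same user that runs the bot inside the container. This check does not confirm that PulseAudio itself is running.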

### Raw Recording Permission Required

Unlike the Video SDK, the Meeting SDK requires explicit recording permission before it exposes raw data:

```cpp
// MUST call StartRawRecording() first
auto* record_ctrl = meeting_service->GetMeetingRecordingController();

SDKError can_record = record_ctrl->CanStartRawRecording();
if (can_record == SDKERR_SUCCESS) {
    record_ctrl->StartRawRecording();
    // NOW you can subscribe to audio/video
} else {
    // Need: host/co-host status OR recording token
}
```

**Ways to get permission**:
1. Bot is host/co-host
2. Host grants recording permission
3. Use `recording_token` parameter (get via [REST API](https://developers.zoom.us/docs/meeting-sdk/apis/#operation/meetingLocalRecordingJoinToken))
4. Use `app_privilege_token` (OBF) when joining
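
When the host grants permission after the bot joins, the first check can fail and a later one succeed. A minimal sketch of bounded, non-blocking polling; `RawRecordingPoller` is a hypothetical class, and the two injected functions are assumed to wrap `CanStartRawRecording()` and `StartRawRecording()`:

```cpp
#include <functional>
#include <utility>

// Hypothetical helper: retries raw recording without blocking the event loop.
class RawRecordingPoller {
public:
    enum class State { Waiting, Recording, GaveUp };

    // Assumption: each function returns true when the SDK call returns SDKERR_SUCCESS.
    RawRecordingPoller(std::function<bool()> can_start,
                       std::function<bool()> start, int max_attempts)
        : can_start_(std::move(can_start)), start_(std::move(start)),
          max_attempts_(max_attempts) {}

    // Makes one attempt. Returns true while another attempt should be scheduled.
    bool tick() {
        if (state_ != State::Waiting) return false;
        if (can_start_() && start_()) {
            state_ = State::Recording;
        } else if (++failures_ >= max_attempts_) {
            state_ = State::GaveUp;
        }
        return state_ == State::Waiting;
    }

    State state() const { return state_; }

private:
    std::function<bool()> can_start_;
    std::function<bool()> start_;
    int max_attempts_;
    int failures_ = 0;
    State state_ = State::Waiting;
};
```

The return value of `tick()` matches GLib timeout semantics (true keeps the timer, false removes it), so a `g_timeout_add_seconds()` callback can return it directly. Sleeping inside a callback instead would stall other events on the loop.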

### GLib Main Loop Required

The SDK depends on a running GLib main loop to deliver its callbacks:

```cpp
#include <glib.h>

// Setup main loop
GMainLoop* loop = g_main_loop_new(NULL, FALSE);

// Add timeout for periodic tasks
g_timeout_add_seconds(10, check_meeting_status, NULL);

// Run loop (blocks until quit)
g_main_loop_run(loop);
```

**Without a GLib loop**: callbacks never fire, so the join hangs indefinitely.

### Heap Memory Mode Recommended

Use heap mode for raw data to avoid stack overflows with large frames (one 1280x720 YUV420 frame is about 1.4 MB). Set these options before calling `InitSDK()`:

```cpp
init_params.rawdataOpts.videoRawDataMemoryMode = ZoomSDKRawDataMemoryModeHeap;
init_params.rawdataOpts.shareRawDataMemoryMode = ZoomSDKRawDataMemoryModeHeap;
init_params.rawdataOpts.audioRawDataMemoryMode = ZoomSDKRawDataMemoryModeHeap;
```

### Thread Safety

SDK callbacks execute on SDK threads:
- Don't perform heavy operations in callbacks
- Don't call `CleanUPSDK()` from within callbacks
- Use thread-safe queues for data passing
- Use mutexes for shared state
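
These rules can be sketched as a bounded producer/consumer queue: the callback copies the buffer and returns, and a worker thread does the slow work. `FrameQueue` is a hypothetical class, and dropping the oldest frame when full is an assumed policy, not SDK behavior:

```cpp
#include <condition_variable>
#include <cstddef>
#include <deque>
#include <mutex>
#include <utility>
#include <vector>

// Hypothetical bounded queue between SDK callbacks and a worker thread.
class FrameQueue {
public:
    explicit FrameQueue(std::size_t capacity) : capacity_(capacity ? capacity : 1) {}

    // Called from the callback: copies the data and never waits for free space.
    void push(const char* data, std::size_t len) {
        std::vector<char> copy(data, data + len);  // copy outside the lock
        {
            std::lock_guard<std::mutex> lock(mutex_);
            if (closed_) return;
            if (frames_.size() >= capacity_) frames_.pop_front();  // assumed policy: drop oldest
            frames_.push_back(std::move(copy));
        }
        ready_.notify_one();
    }

    // Called from the worker: blocks until data arrives.
    // Returns false once the queue is closed and drained.
    bool pop(std::vector<char>& out) {
        std::unique_lock<std::mutex> lock(mutex_);
        ready_.wait(lock, [this] { return closed_ || !frames_.empty(); });
        if (frames_.empty()) return false;
        out = std::move(frames_.front());
        frames_.pop_front();
        return true;
    }

    // Rejects further pushes and wakes any waiting worker.
    void close() {
        {
            std::lock_guard<std::mutex> lock(mutex_);
            closed_ = true;
        }
        ready_.notify_all();
    }

private:
    std::size_t capacity_;
    bool closed_ = false;
    std::deque<std::vector<char>> frames_;
    std::mutex mutex_;
    std::condition_variable ready_;
};
```

On shutdown, call `close()`, join the worker, and only then call `CleanUPSDK()` from the main thread. A recording bot that cannot lose audio would need a larger capacity or a spill-to-disk policy.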

## Production Architectures

### Transcription Bot

**See**: [concepts/high-level-scenarios.md#scenario-1-transcription-bot](concepts/high-level-scenarios.md#scenario-1-transcription-bot)

```
Join Meeting → StartRawRecording → Subscribe Audio → 
Stream to AssemblyAI/Whisper → Generate Real-time Transcript
```
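
Whisper models work on 16 kHz audio, so the 32 kHz stream may need downsampling before the streaming step. A minimal sketch, assuming 16-bit mono input; `Downsampler32kTo16k` is a hypothetical class that averages sample pairs, which is only a crude low-pass filter and not a substitute for a proper resampler:

```cpp
#include <cstddef>
#include <cstdint>
#include <vector>

// Hypothetical 2:1 downsampler. Assumption: 16-bit mono samples.
class Downsampler32kTo16k {
public:
    std::vector<std::int16_t> process(const std::int16_t* samples, std::size_t count) {
        std::vector<std::int16_t> out;
        out.reserve(count / 2 + 1);
        for (std::size_t i = 0; i < count; ++i) {
            if (!has_pending_) {
                pending_ = samples[i];  // first half of a pair
                has_pending_ = true;
            } else {
                // The sum is computed as int, so it cannot overflow 16 bits.
                out.push_back(static_cast<std::int16_t>((pending_ + samples[i]) / 2));
                has_pending_ = false;
            }
        }
        return out;
    }

private:
    std::int16_t pending_ = 0;  // carries an odd trailing sample to the next call
    bool has_pending_ = false;
};
```

Use one instance per audio stream so that carried-over samples from different participants are never mixed.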

### Recording Bot

**See**: [concepts/high-level-scenarios.md#scenario-2-recording-bot](concepts/high-level-scenarios.md#scenario-2-recording-bot)

```
Join Meeting → StartRawRecording → Subscribe Audio+Video → 
Write YUV+PCM → FFmpeg Merge → Upload to Storage
```
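
Raw YUV and PCM files carry no headers, so the FFmpeg merge step has to be told their format. A minimal sketch, assuming a fixed resolution and frame rate, 16-bit mono PCM, and an FFmpeg build with `libx264`; `ffmpeg_merge_args` and `run_process` are hypothetical helpers:

```cpp
#include <string>
#include <vector>
#include <sys/types.h>
#include <sys/wait.h>
#include <unistd.h>

// Hypothetical helper. Assumptions: constant size and fps, 16-bit mono PCM at 32 kHz.
std::vector<std::string> ffmpeg_merge_args(const std::string& yuv, const std::string& pcm,
                                           const std::string& output,
                                           int width, int height, int fps) {
    return {
        "ffmpeg", "-y",
        "-f", "rawvideo", "-pixel_format", "yuv420p",
        "-video_size", std::to_string(width) + "x" + std::to_string(height),
        "-framerate", std::to_string(fps), "-i", yuv,
        "-f", "s16le", "-ar", "32000", "-ac", "1", "-i", pcm,
        "-c:v", "libx264", "-c:a", "aac", "-shortest", output,
    };
}

// Hypothetical helper: runs a non-empty argv without a shell.
// Returns the exit code, or -1 on fork/wait failure or abnormal exit.
int run_process(const std::vector<std::string>& args) {
    std::vector<char*> argv;
    for (const std::string& a : args) argv.push_back(const_cast<char*>(a.c_str()));
    argv.push_back(nullptr);
    const pid_t pid = fork();
    if (pid < 0) return -1;
    if (pid == 0) {
        execvp(argv[0], argv.data());
        _exit(127);  // reached only if exec failed
    }
    int status = 0;
    if (waitpid(pid, &status, 0) < 0) return -1;
    return WIFEXITED(status) ? WEXITSTATUS(status) : -1;
}
```

Skipping the shell avoids quoting problems in file names. If frames arrive at a variable rate or change resolution mid-meeting, a fixed `-framerate` will drift out of sync with the audio, so normalize frames before writing them.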

### AI Meeting Assistant

**See**: [concepts/high-level-scenarios.md#scenario-3-ai-meeting-assistant](concepts/high-level-scenarios.md#scenario-3-ai-meeting-assistant)

```
Join Meeting → Real-time Transcription → AI Analysis → 
Extract Action Items → Generate Summary
```
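
The action-item step takes transcript lines in and returns a filtered subset. A minimal sketch of that interface that swaps in plain keyword matching for the AI analysis, which is handy for testing the pipeline offline; `extract_action_items` and the cue phrases are hypothetical:

```cpp
#include <cctype>
#include <string>
#include <vector>

// Hypothetical stand-in for the AI step: case-insensitive keyword matching.
std::vector<std::string> extract_action_items(const std::vector<std::string>& lines) {
    // Assumed cue phrases; tune them or replace this function with a model call.
    static const char* const kCues[] = {"i will ", "i'll ", "action item", "follow up"};
    std::vector<std::string> items;
    for (const std::string& line : lines) {
        std::string lower = line;
        for (char& c : lower) {
            c = static_cast<char>(std::tolower(static_cast<unsigned char>(c)));
        }
        for (const char* cue : kCues) {
            if (lower.find(cue) != std::string::npos) {
                items.push_back(line);  // keep the original casing
                break;                  // add each line at most once
            }
        }
    }
    return items;
}
```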

## Sample Applications

**Official Repositories**:

| Sample | Description | Link |
|--------|-------------|------|
| **Raw Recording Sample** | Traditional C++ approach with config.txt | [GitHub](https://github.com/zoom/meetingsdk-linux-raw-recording-sample) |
| **Headless Sample** | Modern TOML-based with CLI, Docker Compose | [GitHub](https://github.com/zoom/meetingsdk-headless-linux-sample) |

**What Each Demonstrates**:

- **Raw Recording Sample**: Complete raw data workflow, PulseAudio setup, Docker multi-distro support
- **Headless Sample**: AssemblyAI integration, Anthropic AI, production-ready config management

## Documentation Library

### Core Concepts
- **[linux.md](linux.md)** - Quick start & core workflow
- **[concepts/high-level-scenarios.md](concepts/high-level-scenarios.md)** - Production bot architectures
- **[meeting-sdk-bot.md](meeting-sdk-bot.md)** - Resilient bot with retry logic

### Platform Reference
- **[references/linux-reference.md](references/linux-reference.md)** - Dependencies, CMake, Docker, troubleshooting

### Authentication
- **[../references/authorization.md](../references/authorization.md)** - SDK JWT generation
- **[../references/bot-authentication.md](../references/bot-authentication.md)** - Bot token types (ZAK, OBF, JWT)

### Advanced Features
- **[../references/breakout-rooms.md](../references/breakout-rooms.md)** - Programmatic breakout rooms
- **[../references/ai-companion.md](../references/ai-companion.md)** - AI Companion controls

## Common Issues

| Issue | Cause | Solution |
|-------|-------|----------|
| **No audio in Docker** | Missing PulseAudio config | Create `~/.config/zoomus.conf` |
| **Raw recording denied** | No permission | Use host/co-host OR recording token |
| **Callbacks not firing** | Missing GLib main loop | Add `g_main_loop_run()` |
| **Build errors (XCB)** | Missing X11 libraries | Install libxcb packages |
| **Segfault on auth** | OpenSSL version mismatch | Install libssl1.1 |

**Complete troubleshooting**: [references/linux-reference.md#troubleshooting](references/linux-reference.md#troubleshooting)

## Resources

- **Official Docs**: https://developers.zoom.us/docs/meeting-sdk/linux/
- **API Reference**: https://marketplacefront.zoom.us/sdk/meeting/linux/
- **Dev Forum**: https://devforum.zoom.us/
- **GitHub Samples**: 
  - https://github.com/zoom/meetingsdk-linux-raw-recording-sample
  - https://github.com/zoom/meetingsdk-headless-linux-sample

---

**Need help?** Start with the [linux.md](linux.md) quick start, then explore [high-level-scenarios.md](concepts/high-level-scenarios.md) for production patterns.

## Operations

- [RUNBOOK.md](RUNBOOK.md) - 5-minute preflight and debugging checklist.
