# High-Level Scenarios for Meeting SDK Linux

This guide covers common bot architectures whose overall flow stays stable across SDK versions, along with techniques for absorbing API changes when field names, signatures, or enum values shift.

## Scenario 1: Transcription Bot

**Goal**: Join meetings and transcribe conversations in real time.

### Architecture

```
┌─────────────┐    ┌──────────────┐    ┌─────────────────┐    ┌──────────────┐
│   Meeting   │───►│  Meeting SDK │───►│  Audio Stream   │───►│ Transcription│
│   Starts    │    │  Join + Auth │    │  (PCM 32kHz)    │    │   Service    │
└─────────────┘    └──────────────┘    └─────────────────┘    └──────────────┘
                           │                      │                     │
                           ▼                      ▼                     ▼
                   ┌──────────────┐    ┌─────────────────┐    ┌──────────────┐
                   │ StartRaw     │    │ onMixedAudio    │    │  Store       │
                   │ Recording    │    │ RawDataReceived │    │  Transcript  │
                   └──────────────┘    └─────────────────┘    └──────────────┘
```

### Core Pattern (Version-Flexible)

```cpp
// STEP 1: Initialize (stable across versions)
InitParam init_params;
init_params.strWebDomain = "https://zoom.us";
init_params.enableLogByDefault = true;
// Confirm the exact spelling of this field in your SDK headers
init_params.rawdataOpts.audioRawDataMemoryMode = ZoomSDKRawDataMemoryModeHeap;
InitSDK(init_params);

// STEP 2: Authenticate (JWT token - stable)
AuthContext auth_ctx;
auth_ctx.jwt_token = getJWTToken();  // Generate from SDK credentials
CreateAuthService(&auth_service);
auth_service->SDKAuth(auth_ctx);

// STEP 3: Join meeting (flexible - check SDK version for exact field names)
JoinParam join_param;
join_param.userType = SDK_UT_WITHOUT_LOGIN;
auto& params = join_param.param.withoutloginuserJoin;
params.meetingNumber = meeting_number;
params.userName = "Transcription Bot";
params.psw = meeting_password;

// Version-flexible: Check if these fields exist in your SDK version
// params.app_privilege_token = obf_token;  // v5.15+
// params.onBehalfToken = obf_token;        // Some versions
// params.userZAK = zak_token;              // Alternative

meeting_service->Join(join_param);

// STEP 4: In onMeetingStatusChanged callback
if (status == MEETING_STATUS_INMEETING) {
    // Get recording controller (pattern stable)
    auto* record_ctrl = meeting_service->GetMeetingRecordingController();
    
    // Start raw recording (enables raw data access)
    if (record_ctrl->CanStartRawRecording() == SDKERR_SUCCESS) {
        record_ctrl->StartRawRecording();
    }
    
    // Subscribe to audio
    auto* audio_helper = GetAudioRawdataHelper();
    audio_helper->subscribe(new TranscriptionAudioDelegate());
}

// STEP 5: Process audio
class TranscriptionAudioDelegate : public IZoomSDKAudioRawDataDelegate {
    void onMixedAudioRawDataReceived(AudioRawData* data) override {
        // Send PCM data to transcription service
        sendToTranscriptionAPI(data->GetBuffer(), data->GetBufferLen());
    }
};
```
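
Network calls inside the audio callback can stall it, so one option is to copy the PCM into a buffer and let a worker thread send fixed-size chunks. This is a minimal sketch, assuming 16-bit mono PCM; `PcmChunker` and the 100 ms chunk size are hypothetical choices, not part of the SDK.

```cpp
#include <cstddef>
#include <deque>
#include <mutex>
#include <optional>
#include <vector>

// Hypothetical helper: regroups arbitrary-sized PCM buffers into fixed-size chunks.
class PcmChunker {
public:
    PcmChunker(std::size_t sample_rate, std::size_t chunk_ms)
        : chunk_bytes_(sample_rate * chunk_ms / 1000 * kBytesPerSample) {}

    // Called from the audio callback: copies the bytes and returns.
    void push(const char* buf, std::size_t len) {
        std::lock_guard<std::mutex> lock(mu_);
        pending_.insert(pending_.end(), buf, buf + len);
    }

    // Called from a worker thread: returns one full chunk, or nothing if too few bytes are queued.
    std::optional<std::vector<char>> pop() {
        std::lock_guard<std::mutex> lock(mu_);
        if (pending_.size() < chunk_bytes_) return std::nullopt;
        auto end = pending_.begin() + static_cast<std::ptrdiff_t>(chunk_bytes_);
        std::vector<char> chunk(pending_.begin(), end);
        pending_.erase(pending_.begin(), end);
        return chunk;
    }

    std::size_t chunkBytes() const { return chunk_bytes_; }

private:
    static constexpr std::size_t kBytesPerSample = 2;  // Assumption: 16-bit mono
    std::size_t chunk_bytes_;
    std::deque<char> pending_;
    std::mutex mu_;
};
```

At 32 kHz, `PcmChunker(32000, 100)` yields 3200 samples, or 6400 bytes, per chunk. The delegate would call `push(data->GetBuffer(), data->GetBufferLen())` instead of sending directly.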

### Version Handling Strategy

**Flexible field access**:
```cpp
// Define a macro to check field existence at compile time
#ifdef HAS_APP_PRIVILEGE_TOKEN
    params.app_privilege_token = token;
#elif defined(HAS_ON_BEHALF_TOKEN)
    params.onBehalfToken = token;
#else
    params.userZAK = token;
#endif
```
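
As an alternative to hand-maintained macros, the C++17 detection idiom lets the compiler check whether a field exists. The sketch below assumes the field names used above; `setJoinToken` and the two mock structs are hypothetical stand-ins for the real join parameter type.

```cpp
#include <type_traits>
#include <utility>

// True when T has a member named onBehalfToken.
template <typename T, typename = void>
struct has_on_behalf_token : std::false_type {};

template <typename T>
struct has_on_behalf_token<T, std::void_t<decltype(std::declval<T&>().onBehalfToken)>>
    : std::true_type {};

// Hypothetical helper: uses the OBF field when it exists, otherwise falls back to ZAK.
// Returns true if the OBF field was set.
template <typename Params>
bool setJoinToken(Params& params,
                  [[maybe_unused]] const char* obf_token,
                  [[maybe_unused]] const char* zak_token) {
    if constexpr (has_on_behalf_token<Params>::value) {
        params.onBehalfToken = obf_token;
        return true;
    } else {
        params.userZAK = zak_token;
        return false;
    }
}

// Hypothetical mocks of an older and a newer join parameter struct.
struct OldJoinParams { const char* userZAK = nullptr; };
struct NewJoinParams { const char* userZAK = nullptr; const char* onBehalfToken = nullptr; };
```

The function must be a template: `if constexpr` only skips instantiating the unused branch when the condition depends on a template parameter.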

**Runtime capability detection**:
```cpp
SDKError canRecord = record_ctrl->CanStartRawRecording();
if (canRecord != SDKERR_SUCCESS) {
    // Fallback: Try local recording
    if (record_ctrl->CanStartRecording(true) == SDKERR_SUCCESS) {
        record_ctrl->StartRecording(time, path);
    }
}
```

### Key Resilience Patterns

1. **Always check CanXXX() before calling XXX()**
2. **Have fallback authentication methods** (OBF → ZAK → password-only)
3. **Detect capabilities** instead of assuming they exist
4. **Use error codes** to decide whether to retry, fall back, or abort
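
The OBF → ZAK → password-only fallback can be sketched as a small state machine, which suits a join result that arrives later in a status callback. All names here are hypothetical, and mapping real SDK failure codes to `FailureKind` is left to the application.

```cpp
#include <cstddef>
#include <optional>
#include <utility>
#include <vector>

// Hypothetical application-level enums, not SDK types.
enum class AuthMethod { Obf, Zak, PasswordOnly };
enum class FailureKind { AuthRejected, Fatal };

class AuthFallback {
public:
    // Methods are tried in the given order; list only those you hold credentials for.
    explicit AuthFallback(std::vector<AuthMethod> methods) : methods_(std::move(methods)) {}

    // Method to use for the next join attempt, or nothing if none remain.
    std::optional<AuthMethod> current() const {
        if (index_ >= methods_.size()) return std::nullopt;
        return methods_[index_];
    }

    // Advances on an auth rejection; gives up entirely on a fatal error.
    std::optional<AuthMethod> onFailure(FailureKind kind) {
        if (kind == FailureKind::Fatal) {
            index_ = methods_.size();
        } else if (index_ < methods_.size()) {
            ++index_;
        }
        return current();
    }

private:
    std::vector<AuthMethod> methods_;
    std::size_t index_ = 0;
};
```

Separating fatal failures (for example, a meeting that has already ended) avoids retrying joins that no credential can fix.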

---

## Scenario 2: Recording Bot (Video + Audio)

**Goal**: Record meetings with synchronized audio and video.

### Architecture

```
┌──────────────┐    ┌──────────────────┐    ┌──────────────┐
│ Join Meeting │───►│ StartRawRecording│───►│ Subscribe    │
│              │    │                  │    │ Audio+Video  │
└──────────────┘    └──────────────────┘    └──────────────┘
                                                    │
                         ┌──────────────────────────┴─────────────────┐
                         ▼                                            ▼
                  ┌──────────────┐                           ┌──────────────┐
                  │ Write YUV420 │                           │ Write PCM    │
                  │ video.yuv    │                           │ audio.pcm    │
                  └──────────────┘                           └──────────────┘
                         │                                            │
                         └──────────────────────────────────────────┬─┘
                                                                     ▼
                                                            ┌──────────────┐
                                                            │ FFmpeg Merge │
                                                            │   output.mp4 │
                                                            └──────────────┘
```

### Core Pattern

```cpp
// After joining and starting raw recording...

// Video subscription
class VideoRecorderDelegate : public IZoomSDKRendererDelegate {
    std::ofstream videoFile;
    
    void onRawDataFrameReceived(YUVRawDataI420* data) override {
        int width = data->GetStreamWidth();
        int height = data->GetStreamHeight();
        
        // YUV420 format: Y + U + V planes (contiguous)
        videoFile.write(data->GetYBuffer(), width * height);
        videoFile.write(data->GetUBuffer(), (width/2) * (height/2));
        videoFile.write(data->GetVBuffer(), (width/2) * (height/2));
    }
};

IZoomSDKRenderer* video_renderer;
createRenderer(&video_renderer, new VideoRecorderDelegate());
video_renderer->setRawDataResolution(ZoomSDKResolution_720P);
video_renderer->subscribe(user_id, RAW_DATA_TYPE_VIDEO);

// Audio subscription
class AudioRecorderDelegate : public IZoomSDKAudioRawDataDelegate {
    std::ofstream audioFile;
    
    void onMixedAudioRawDataReceived(AudioRawData* data) override {
        audioFile.write((char*)data->GetBuffer(), data->GetBufferLen());
    }
};

auto* audio_helper = GetAudioRawdataHelper();
audio_helper->subscribe(new AudioRecorderDelegate());

// Post-processing with FFmpeg
system("ffmpeg -video_size 1280x720 -pixel_format yuv420p -f rawvideo -i video.yuv "
       "-f s16le -ar 32000 -ac 1 -i audio.pcm "
       "-c:v libx264 -c:a aac -shortest output.mp4");
```
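
A raw `.yuv` file has no timestamps, so FFmpeg plays it at a fixed rate; if frames arrive unevenly, the video drifts away from the audio. One way to keep them aligned is to duplicate or drop frames so the file matches wall-clock time. This is a minimal sketch; `FramePacer` is hypothetical, and it assumes elapsed time is measured from the first audio sample written.

```cpp
#include <cstdint>

// Hypothetical helper: converts irregular frame arrivals into a constant frame rate.
class FramePacer {
public:
    explicit FramePacer(int fps) : fps_(fps) {}

    // Returns how many copies of the incoming frame to write.
    // 0 drops an early frame; more than 1 fills a gap with duplicates.
    std::int64_t copiesToWrite(std::int64_t elapsed_ms) {
        // Number of output slots that should be filled by now (slot 0 starts at t = 0).
        const std::int64_t target = elapsed_ms * fps_ / 1000 + 1;
        if (target <= written_) return 0;
        const std::int64_t copies = target - written_;
        written_ = target;
        return copies;
    }

private:
    std::int64_t fps_;
    std::int64_t written_ = 0;
};
```

The `fps` value should match the rate FFmpeg uses for the input (set with `-framerate`; raw video input defaults to 25).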

### Handling Resolution Changes

**Flexible resolution selection** (adapt to SDK version):
```cpp
// Try highest resolution available, fall back gracefully
ZoomSDKResolution resolutions[] = {
    ZoomSDKResolution_1080P,
    ZoomSDKResolution_720P,
    ZoomSDKResolution_360P
};

for (auto res : resolutions) {
    SDKError err = video_renderer->setRawDataResolution(res);
    if (err == SDKERR_SUCCESS) {
        std::cout << "Using resolution: " << res << std::endl;
        break;
    }
}
```
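
If incoming frames differ from the requested resolution or change size mid-meeting, a raw file decoded with one fixed `-video_size` becomes corrupt. A sketch of one mitigation is to rescale every frame to a fixed output size before writing. It uses nearest-neighbor scaling for brevity and assumes tightly packed planes; `scalePlane` and `scaleI420` are hypothetical helpers.

```cpp
#include <cstddef>
#include <vector>

// Hypothetical helper: nearest-neighbor scales one plane and appends it to out.
// Assumption: rows are tightly packed (stride == width).
void scalePlane(const char* src, int src_w, int src_h,
                int dst_w, int dst_h, std::vector<char>& out) {
    for (int y = 0; y < dst_h; ++y) {
        const int sy = y * src_h / dst_h;
        for (int x = 0; x < dst_w; ++x) {
            const int sx = x * src_w / dst_w;
            out.push_back(src[static_cast<std::size_t>(sy) * src_w + sx]);
        }
    }
}

// Hypothetical helper: returns one packed I420 frame (Y, then U, then V) at dst_w x dst_h.
std::vector<char> scaleI420(const char* y, const char* u, const char* v,
                            int src_w, int src_h, int dst_w, int dst_h) {
    auto half = [](int n) { return (n + 1) / 2; };  // Chroma size, rounded up
    std::vector<char> out;
    out.reserve(static_cast<std::size_t>(dst_w) * dst_h +
                2 * static_cast<std::size_t>(half(dst_w)) * half(dst_h));
    scalePlane(y, src_w, src_h, dst_w, dst_h, out);
    scalePlane(u, half(src_w), half(src_h), half(dst_w), half(dst_h), out);
    scalePlane(v, half(src_w), half(src_h), half(dst_w), half(dst_h), out);
    return out;
}
```

This stretches frames whose aspect ratio differs from the target; a production recorder would likely letterbox and use a higher-quality scaler.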

---

## Scenario 3: AI Meeting Assistant

**Goal**: Real-time meeting analysis with AI (sentiment, action items, summaries).

### Architecture

```
┌──────────────┐    ┌─────────────────┐    ┌──────────────┐    ┌──────────────┐
│ Audio Stream │───►│  Transcription  │───►│ AI Analysis  │───►│   Actions    │
│  (Real-time) │    │  (AssemblyAI)   │    │ (Anthropic)  │    │  Identified  │
└──────────────┘    └─────────────────┘    └──────────────┘    └──────────────┘
                             │                      │                    │
                             ▼                      ▼                    ▼
                    ┌─────────────────┐   ┌─────────────────┐  ┌──────────────┐
                    │  Speaker        │   │  Sentiment      │  │  Generate    │
                    │  Diarization    │   │  Analysis       │  │  Summary     │
                    └─────────────────┘   └─────────────────┘  └──────────────┘
```

### Core Pattern

```cpp
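#include <string>
#include <vector>

// Shared state used by the handlers below (AIClient is an app-defined wrapper)
AIClient ai_client;                         // Anthropic/OpenAI
std::string meeting_context;
std::vector<std::string> meeting_insights;

// Real-time streaming transcription
class AIAssistantAudioDelegate : public IZoomSDKAudioRawDataDelegate {
    WebSocketClient transcription_ws;  // App-defined AssemblyAI WebSocket wrapper
    
public:
    void onMixedAudioRawDataReceived(AudioRawData* data) override {
        // Stream audio to real-time transcription
        transcription_ws.send_audio(data->GetBuffer(), data->GetBufferLen());
    }
    // Also override the interface's remaining pure virtual callbacks (see your SDK headers)
};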

// Process transcription results
void onTranscriptReceived(const std::string& text, const std::string& speaker) {
    // Accumulate context
    meeting_context += speaker + ": " + text + "\n";
    
    // Every 30 seconds, analyze with AI
    if (should_analyze()) {
        std::string analysis = ai_client.analyze(meeting_context, {
            "extract_action_items",
            "detect_decisions",
            "identify_blockers"
        });
        
        // Store results
        meeting_insights.push_back(analysis);
    }
}

// Post-meeting summary
void onMeetingEnded() {
    std::string summary = ai_client.summarize(meeting_context, meeting_insights);
    save_to_database(meeting_id, summary);
    send_email_summary(participants, summary);
}
```
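
The `should_analyze()` check above is not defined; a minimal sketch of it is a throttle on a monotonic clock. `AnalysisThrottle` is a hypothetical name, and the current time is passed in so the logic can be tested without waiting.

```cpp
#include <chrono>

// Hypothetical helper: allows at most one analysis per interval.
class AnalysisThrottle {
public:
    using Clock = std::chrono::steady_clock;  // Monotonic: unaffected by system clock changes

    AnalysisThrottle(std::chrono::seconds interval, Clock::time_point start)
        : interval_(interval), last_(start) {}

    // Returns true and restarts the interval once enough time has passed.
    bool shouldAnalyze(Clock::time_point now) {
        if (now - last_ < interval_) return false;
        last_ = now;
        return true;
    }

private:
    std::chrono::seconds interval_;
    Clock::time_point last_;
};
```

With a 30-second interval, `should_analyze()` could simply return `throttle.shouldAnalyze(AnalysisThrottle::Clock::now())`. Because it is only checked when a transcript arrives, silent stretches trigger no AI calls.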

### Version Flexibility: Chat Integration

Some SDK versions support in-meeting chat:
```cpp
// Try to send AI insights to meeting chat
auto* chat_ctrl = meeting_service->GetMeetingChatController();
if (chat_ctrl) {
    // Check if available
    if (chat_ctrl->CanSendChat()) {
        chat_ctrl->SendChatTo("AI detected action item: ...");
    }
}
```

---

## Scenario 4: Monitoring & Quality Bot

**Goal**: Monitor meeting quality metrics and alert on issues.

### Core Pattern

```cpp
// Get service quality info
auto* meeting_info = meeting_service->GetMeetingInfo();

// Polling loop (GLib timeout)
gboolean check_quality(gpointer data) {
    // Audio stats
    auto* audio_stats = meeting_info->GetAudioStatistics();
    if (audio_stats) {
        int jitter = audio_stats->jitter;
        int packet_loss = audio_stats->packet_loss_percent;
        
        if (packet_loss > 5) {
            alert("High packet loss: " + std::to_string(packet_loss) + "%");
        }
    }
    
    // Video stats
    auto* video_stats = meeting_info->GetVideoStatistics();
    if (video_stats) {
        int fps = video_stats->fps;
        int resolution_width = video_stats->width;
        
        if (fps < 15) {
            alert("Low FPS: " + std::to_string(fps));
        }
    }
    
    return TRUE;  // Continue polling
}

// Setup polling
g_timeout_add_seconds(10, check_quality, nullptr);
```
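
Alerting on every bad sample can be noisy, since a single spike fires an alert and a long outage fires one every poll. A sketch of one way to debounce this: alert once after several consecutive breaches, then re-arm on recovery. `SustainedAlert` and the count of three polls are hypothetical.

```cpp
// Hypothetical helper: fires once per sustained breach.
class SustainedAlert {
public:
    explicit SustainedAlert(int required_polls) : required_(required_polls) {}

    // Call once per poll; returns true only on the poll that completes the streak.
    bool update(bool breached) {
        if (!breached) {
            streak_ = 0;  // Recovered: re-arm
            return false;
        }
        if (streak_ >= required_) return false;  // Already alerted for this breach
        return ++streak_ == required_;
    }

private:
    int required_;
    int streak_ = 0;
};
```

For example, `SustainedAlert loss_alert(3)` checked with `loss_alert.update(packet_loss > 5)` alerts on the third bad poll in a row.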

---

## Version Migration Guide

### When SDK Updates

1. **Read release notes** for breaking changes
2. **Check header files** for actual method signatures
3. **Test compilation** with `-Werror=deprecated`
4. **Update authentication** if new token types added
5. **Verify raw data flow** still works

### Common Breaking Changes

| Change Type | Example | Mitigation |
|-------------|---------|------------|
| Struct field rename | `withoutloginuserJoin` → `withoutLoginUserJoin` | Use `#ifdef` or update |
| Method signature change | `subscribe(user_id)` → `subscribe(user_id, type)` | Check return codes |
| Enum value rename | `SDKERR_NORECORDINGINPROCESS` → `SDKERR_NO_RECORDING_IN_PROCESS` | Map old → new |
| New required field | `app_privilege_token` becomes mandatory | Add to config |
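
The signature change in the table can be isolated behind a single adapter that picks whichever overload compiles. This is a minimal sketch using SFINAE with overload ranking; `subscribeCompat` and the mock renderers are hypothetical.

```cpp
#include <cstdint>

// Preferred overload (exact match on the int tag): subscribe(user_id, type).
template <typename Renderer, typename Type>
auto subscribeImpl(Renderer& r, std::uint32_t user_id, Type type, int)
    -> decltype(r.subscribe(user_id, type)) {
    return r.subscribe(user_id, type);
}

// Fallback overload (needs an int -> long conversion): subscribe(user_id).
template <typename Renderer, typename Type>
auto subscribeImpl(Renderer& r, std::uint32_t user_id, Type, long)
    -> decltype(r.subscribe(user_id)) {
    return r.subscribe(user_id);
}

// Hypothetical adapter: the only entry point application code calls.
template <typename Renderer, typename Type>
auto subscribeCompat(Renderer& r, std::uint32_t user_id, Type type) {
    return subscribeImpl(r, user_id, type, 0);
}

// Hypothetical mocks; each returns the number of arguments it accepts.
struct OldRenderer { int subscribe(std::uint32_t) { return 1; } };
struct NewRenderer { int subscribe(std::uint32_t, int) { return 2; } };
```

If neither overload matches, the build fails at the adapter, which points directly at the API change.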

### Testing Strategy

```cpp
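// Version detection at compile time.
// Define ZOOM_SDK_VERSION in your build if the headers do not provide it,
// encoded as major * 10000 + minor * 100 + patch.
#if ZOOM_SDK_VERSION >= 51500  // v5.15.0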
    #define USE_OBF_TOKEN
#endif

// Runtime capability testing
bool test_raw_recording() {
    auto* ctrl = meeting_service->GetMeetingRecordingController();
    return ctrl && ctrl->CanStartRawRecording() == SDKERR_SUCCESS;
}
```
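
The same integer encoding (`51500` for v5.15.0) can be computed at runtime from a version string. This sketch assumes the string contains `major.minor.patch`, possibly with a prefix or trailing build number; `encodeVersion` is hypothetical, so confirm the format your SDK build reports.

```cpp
#include <cstdio>
#include <string>

// Hypothetical helper: "5.15.0" -> 51500. Returns -1 if the string cannot be encoded.
int encodeVersion(const std::string& version) {
    // Skip any prefix such as "v".
    const auto start = version.find_first_of("0123456789");
    if (start == std::string::npos) return -1;

    int major_v = 0, minor_v = 0, patch_v = 0;
    if (std::sscanf(version.c_str() + start, "%d.%d.%d", &major_v, &minor_v, &patch_v) != 3) {
        return -1;
    }
    // The encoding reserves two digits each for minor and patch.
    if (minor_v < 0 || minor_v > 99 || patch_v < 0 || patch_v > 99) return -1;
    return major_v * 10000 + minor_v * 100 + patch_v;
}
```

Logging the encoded value at startup and comparing it with the compile-time value helps catch a binary loaded against a different SDK library than it was built with.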

---

## Docker Deployment Patterns

### Multi-Stage Build (Version-Flexible)

```dockerfile
FROM ubuntu:22.04 AS builder

# Install dependencies (stable)
RUN apt-get update && apt-get install -y \
    build-essential cmake \
    libx11-xcb1 libxcb-xfixes0 libxcb-shape0 \
    libglib2.0-dev libcurl4-openssl-dev

# Copy SDK (any version)
COPY zoom-meeting-sdk-linux_*.tar.gz /tmp/
RUN cd /tmp && tar xzf zoom-meeting-sdk-linux_*.tar.gz

# Build app
COPY . /app
WORKDIR /app
RUN cmake -B build && cd build && make

# Runtime stage
FROM ubuntu:22.04
COPY --from=builder /app/build/meetingBot /usr/local/bin/
COPY --from=builder /tmp/lib*.so /usr/local/lib/

# PulseAudio setup (required for raw audio)
RUN apt-get update && apt-get install -y pulseaudio && \
    mkdir -p ~/.config && \
    echo "[General]\nsystem.audio.type=default" > ~/.config/zoomus.conf

CMD ["meetingBot"]
```
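
The image writes `zoomus.conf` into the build user's home directory, so a container run as a different user would not find it. A minimal sketch of a startup guard, assuming the same path and contents as the Dockerfile; `ensureZoomConf` is a hypothetical helper.

```cpp
#include <filesystem>
#include <fstream>
#include <system_error>

// Hypothetical helper: creates <home>/.config/zoomus.conf if it is missing.
// Returns true if the file exists afterwards; an existing file is left untouched.
bool ensureZoomConf(const std::filesystem::path& home) {
    namespace fs = std::filesystem;
    const fs::path dir = home / ".config";
    const fs::path conf = dir / "zoomus.conf";

    std::error_code ec;
    if (fs::exists(conf, ec)) return true;

    fs::create_directories(dir, ec);
    if (ec) return false;

    std::ofstream out(conf);
    out << "[General]\nsystem.audio.type=default\n";
    out.close();
    return !out.fail();
}
```

Calling it with the value of `HOME` before `InitSDK` keeps the setting in place regardless of the runtime user. Installing PulseAudio does not start it, so the daemon still has to be launched when the container starts.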

---

## Summary: Resilient Bot Checklist

✅ **Always check capabilities** before calling methods  
✅ **Use heap memory mode** for raw data  
✅ **Handle authentication fallbacks** (OBF → ZAK → password)  
✅ **Detect SDK version** at compile/runtime  
✅ **Test with actual SDK headers**, not documentation examples  
✅ **Setup PulseAudio** for Docker/headless environments  
✅ **Parse error codes** to adapt behavior  
✅ **Keep authentication tokens fresh** (regenerate before expiry)  
✅ **Log everything** for debugging version-specific issues
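
The token freshness item can be sketched as a cache that regenerates a token once it is within a safety margin of expiry. `Token`, `TokenCache`, and the margin are hypothetical; the generator is assumed to sign or fetch a token and report its expiry time.

```cpp
#include <chrono>
#include <functional>
#include <optional>
#include <string>
#include <utility>

// Hypothetical token type: value plus absolute expiry time.
struct Token {
    std::string value;
    std::chrono::system_clock::time_point expires_at;
};

// Hypothetical helper: hands out a cached token, regenerating it shortly before expiry.
class TokenCache {
public:
    TokenCache(std::function<Token()> generate, std::chrono::seconds margin)
        : generate_(std::move(generate)), margin_(margin) {}

    std::string get(std::chrono::system_clock::time_point now) {
        // Regenerate on first use or once now is within the margin of expiry.
        if (!token_ || now + margin_ >= token_->expires_at) {
            token_ = generate_();
        }
        return token_->value;
    }

private:
    std::function<Token()> generate_;
    std::chrono::seconds margin_;
    std::optional<Token> token_;
};
```

The wall clock (`system_clock`) is used here because token expiry is normally expressed as an absolute timestamp.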
