# Zoom Meeting SDK (Linux)

Embed Zoom meeting capabilities into Linux applications for headless meeting bots and server-side integrations.

## Prerequisites

- Zoom app with Meeting SDK credentials (Client ID & Secret)
- Docker (recommended) or Linux environment (Ubuntu 22+, CentOS 8/9)
- C++ development toolchain (cmake, gcc, g++)
- GLib 2.0, libcurl, pthread

> **Need help with authentication?** See the **[zoom-oauth](../../oauth/SKILL.md)** skill for JWT token generation.

## Overview

The Linux SDK is a **C++ native SDK** designed for:
- **Headless meeting bots** - Join meetings without UI
- **Raw media access** - Capture/send audio/video streams
- **Server-side automation** - Scalable meeting integrations

## Quick Start

### 1. Download Linux SDK

Download the SDK from [Zoom Marketplace](https://marketplace.zoom.us/) and extract `zoom-meeting-sdk-linux_x86_64-{version}.tar`.

### 2. Set Up Project Structure

```
your-project/
  demo/
    include/h/          # SDK headers
    lib/zoom_meeting_sdk/
      libmeetingsdk.so
      libmeetingsdk.so.1  # symlink
      qt_libs/
      json/translations.json
    meeting_sdk_demo.cpp
    CMakeLists.txt
    config.txt
```

Copy SDK files:
```bash
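# Run from a directory that holds both the extracted SDK files and demo/
mkdir -p demo/include/h demo/lib/zoom_meeting_sdk/json

cp -r h/* demo/include/h/
cp lib*.so demo/lib/zoom_meeting_sdk/
cp -r qt_libs demo/lib/zoom_meeting_sdk/
cp translation.json demo/lib/zoom_meeting_sdk/json/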

# Create required symlink
cd demo/lib/zoom_meeting_sdk/
ln -s libmeetingsdk.so libmeetingsdk.so.1
```

### 3. Configure Credentials

Create `config.txt`:
```
meeting_number: "1234567890"
token: "YOUR_JWT_TOKEN"
meeting_password: "password123"
recording_token: ""
GetVideoRawData: "true"
GetAudioRawData: "true"
SendVideoRawData: "false"
SendAudioRawData: "false"
```
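
The SDK does not read this file; your application does. A minimal parser sketch, assuming one `key: "value"` pair per line with no escaped quotes. `ParseConfig`, `LoadConfig`, and `IsEnabled` are hypothetical helper names.

```cpp
#include <fstream>
#include <map>
#include <sstream>
#include <stdexcept>
#include <string>

using Config = std::map<std::string, std::string>;

// Hypothetical helper: parses lines of the form  key: "value"
// Assumption: values contain no escaped quotes.
Config ParseConfig(const std::string& text) {
    Config config;
    std::istringstream in(text);
    std::string line;
    while (std::getline(in, line)) {
        const auto colon = line.find(':');
        if (colon == std::string::npos) continue;  // not a key/value line

        const auto open = line.find('"', colon);
        const auto close = line.rfind('"');
        if (open == std::string::npos || close == open) continue;  // unquoted value

        config[line.substr(0, colon)] = line.substr(open + 1, close - open - 1);
    }
    return config;
}

// Hypothetical helper: reads the whole file, then parses it.
Config LoadConfig(const std::string& path) {
    std::ifstream file(path);
    if (!file) throw std::runtime_error("cannot open " + path);
    std::ostringstream buffer;
    buffer << file.rdbuf();
    return ParseConfig(buffer.str());
}

// Hypothetical helper: a flag is on only when its value is exactly "true".
bool IsEnabled(const Config& config, const std::string& key) {
    const auto it = config.find(key);
    return it != config.end() && it->second == "true";
}
```

For example, `IsEnabled(LoadConfig("config.txt"), "GetVideoRawData")` decides whether to subscribe to video.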

### 4. Build & Run

```bash
cd demo
cmake -B build
cd build
make
cd ../bin  # assumes CMakeLists.txt writes the executable to demo/bin
./meetingSDKDemo
```

## Core Workflow

```
┌─────────────┐    ┌─────────────┐    ┌─────────────┐    ┌─────────────┐
│  InitSDK    │───►│  AuthSDK    │───►│ JoinMeeting │───►│ Raw Data    │
│             │    │  (JWT)      │    │             │    │ Subscribe   │
└─────────────┘    └─────────────┘    └─────────────┘    └─────────────┘
                         │                   │
                         ▼                   ▼
                   OnAuthComplete      onInMeeting
                     callback           callback
```
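
Authentication and joining complete through callbacks, so each step should wait for the previous one. One way to enforce that order is a small state machine. This is a sketch only: `BotState`, `BotEvent`, and `BotWorkflow` are hypothetical and not part of the SDK.

```cpp
// Hypothetical types mirroring the stages in the diagram.
enum class BotState { Created, Initialized, Authenticated, InMeeting, Subscribed };
enum class BotEvent { InitSucceeded, AuthCallback, InMeetingCallback, SubscribeSucceeded };

class BotWorkflow {
public:
    // Returns false and leaves the state unchanged if the event is out of order.
    bool Handle(BotEvent event) {
        switch (event) {
            case BotEvent::InitSucceeded:
                return Advance(BotState::Created, BotState::Initialized);
            case BotEvent::AuthCallback:
                return Advance(BotState::Initialized, BotState::Authenticated);
            case BotEvent::InMeetingCallback:
                return Advance(BotState::Authenticated, BotState::InMeeting);
            case BotEvent::SubscribeSucceeded:
                return Advance(BotState::InMeeting, BotState::Subscribed);
        }
        return false;
    }

    BotState State() const { return state_; }

private:
    // Moves to `to` only when currently in `from`.
    bool Advance(BotState from, BotState to) {
        if (state_ != from) return false;
        state_ = to;
        return true;
    }

    BotState state_ = BotState::Created;
};
```

Calling `Handle` from each callback makes out-of-order or duplicate callbacks easy to detect and log.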

## Code Examples

### 1. Initialize SDK

```cpp
#include "zoom_sdk.h"

USING_ZOOM_SDK_NAMESPACE

void InitMeetingSDK() {
    SDKError err(SDKERR_SUCCESS);
    InitParam initParam;

    initParam.strWebDomain = "https://zoom.us";
    initParam.strSupportUrl = "https://zoom.us";
    initParam.emLanguageID = LANGUAGE_English;
    initParam.enableLogByDefault = true;
    initParam.enableGenerateDump = true;

    err = InitSDK(initParam);
    if (err != SDKERR_SUCCESS) {
        std::cerr << "Init meetingSdk:error" << std::endl;
    }
}
```

### 2. Authenticate with JWT

```cpp
#include "auth_service_interface.h"

IAuthService* m_pAuthService;

void OnAuthenticationComplete() {
    JoinMeeting();  // Called on successful auth
}

void AuthMeetingSDK() {
    CreateAuthService(&m_pAuthService);
    
    m_pAuthService->SetEvent(
        new AuthServiceEventListener(&OnAuthenticationComplete)
    );
    
    AuthContext param;
    param.jwt_token = token.c_str();  // Your JWT token
    m_pAuthService->SDKAuth(param);
}
```
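
`AuthServiceEventListener` adapts the SDK's event interface to a plain callback. A sketch of that adapter pattern, using hypothetical stand-ins (`MockAuthResult`, `MockAuthEvent`, `onAuthResult`) in place of the real types; take the actual names from `auth_service_interface.h`.

```cpp
#include <functional>
#include <utility>

// Hypothetical stand-ins for the SDK's result enum and event interface.
enum class MockAuthResult { Success, Failure };

struct MockAuthEvent {
    virtual ~MockAuthEvent() = default;
    virtual void onAuthResult(MockAuthResult result) = 0;
};

// Forwards the result to one of two callbacks supplied by the application.
class AuthListener : public MockAuthEvent {
public:
    AuthListener(std::function<void()> onSuccess, std::function<void()> onFailure)
        : onSuccess_(std::move(onSuccess)), onFailure_(std::move(onFailure)) {}

    void onAuthResult(MockAuthResult result) override {
        const auto& callback =
            (result == MockAuthResult::Success) ? onSuccess_ : onFailure_;
        if (callback) callback();  // skip callbacks that were left empty
    }

private:
    std::function<void()> onSuccess_;
    std::function<void()> onFailure_;
};
```

A separate failure callback keeps a headless bot from waiting indefinitely after a rejected JWT.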

### 3. Join Meeting

```cpp
#include "meeting_service_interface.h"

IMeetingService* m_pMeetingService;
ISettingService* m_pSettingService;

void JoinMeeting() {
    CreateMeetingService(&m_pMeetingService);
    CreateSettingService(&m_pSettingService);
    
    // Set event listeners
    m_pMeetingService->SetEvent(
        new MeetingServiceEventListener(&onMeetingJoined, &onMeetingEnds, &onInMeeting)
    );
    
    // Prepare join parameters
    JoinParam joinParam;
    joinParam.userType = SDK_UT_WITHOUT_LOGIN;
    
    JoinParam4WithoutLogin& params = joinParam.param.withoutloginuserJoin;
    params.meetingNumber = std::stoull(meeting_number);
    params.userName = "BotUser";
    params.psw = meeting_password.c_str();
    params.isVideoOff = false;
    params.isAudioOff = false;
    
    m_pMeetingService->Join(joinParam);
}
```
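
`std::stoull` throws on non-numeric input and stops at the first space, so `"123 456 7890"` would parse as `123`. A sketch of a stricter parser (C++17), assuming meeting numbers may be pasted with spaces or hyphens; `ParseMeetingNumber` is a hypothetical helper.

```cpp
#include <cstdint>
#include <optional>
#include <string>

// Hypothetical helper: returns the number, or nullopt if the input is invalid.
std::optional<std::uint64_t> ParseMeetingNumber(const std::string& text) {
    std::string digits;
    for (char c : text) {
        if (c == ' ' || c == '-') continue;           // assumed separators
        if (c < '0' || c > '9') return std::nullopt;  // reject anything else
        digits.push_back(c);
    }
    // Any value of up to 19 digits fits in 64 bits, so stoull cannot throw here.
    if (digits.empty() || digits.size() > 19) return std::nullopt;
    return std::stoull(digits);
}
```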

### 4. Subscribe to Raw Video

```cpp
#include "rawdata/rawdata_renderer_interface.h"
#include "rawdata/zoom_rawdata_api.h"

class ZoomSDKRenderer : public IZoomSDKRendererDelegate {
public:
    void onRawDataFrameReceived(YUVRawDataI420* data) override {
        // YUV420 (I420) format - contiguous planar data (no strides)
        int width = data->GetStreamWidth();
        int height = data->GetStreamHeight();
        
        // Y plane: width * height bytes
        outputFile.write(data->GetYBuffer(), width * height);
        // U plane: (width/2) * (height/2) bytes
        outputFile.write(data->GetUBuffer(), (width / 2) * (height / 2));
        // V plane: (width/2) * (height/2) bytes
        outputFile.write(data->GetVBuffer(), (width / 2) * (height / 2));
    }
    
    void onRawDataStatusChanged(RawDataStatus status) override {}
    void onRendererBeDestroyed() override {}
};

// Subscribe after joining
IZoomSDKRenderer* videoHelper;
ZoomSDKRenderer* videoSource = new ZoomSDKRenderer();

createRenderer(&videoHelper, videoSource);
videoHelper->setRawDataResolution(ZoomSDKResolution_720P);
videoHelper->subscribe(userID, RAW_DATA_TYPE_VIDEO);
```
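
A raw `.yuv` file is only decodable if every frame in it has the same size, and the delivered size may differ from the requested one. A sketch, assuming even dimensions, that computes the I420 frame size and encodes the resolution in the filename; both helpers and the naming scheme are hypothetical.

```cpp
#include <cstddef>
#include <cstdint>
#include <string>

// Hypothetical helper: one full-size Y plane plus two quarter-size chroma planes.
// Assumption: width and height are even.
std::size_t I420FrameBytes(std::size_t width, std::size_t height) {
    return width * height + 2 * ((width / 2) * (height / 2));
}

// Hypothetical naming scheme: one output file per user and resolution.
std::string YuvFileName(std::uint32_t userId, unsigned width, unsigned height) {
    return "video_" + std::to_string(userId) + "_" + std::to_string(width) + "x" +
           std::to_string(height) + ".yuv";
}
```

A 640x360 frame is 345,600 bytes and a 1280x720 frame is 1,382,400 bytes. Opening a new file whenever `YuvFileName` returns a different name keeps each file at a single resolution.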

### 5. Subscribe to Raw Audio

```cpp
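#include <cstdint>
#include <fstream>

#include "rawdata/rawdata_audio_helper_interface.h"
#include "rawdata/zoom_rawdata_api.h"
#include "zoom_sdk_raw_data_def.h"

USING_ZOOM_SDK_NAMESPACE

class ZoomSDKAudioRawData : public IZoomSDKAudioRawDataDelegate {
public:
    void onMixedAudioRawDataReceived(AudioRawData* data) override {
        // Process PCM audio (mixed from all participants)
        pcmFile.write((char*)data->GetBuffer(), data->GetBufferLen());
    }

    void onOneWayAudioRawDataReceived(AudioRawData* data, uint32_t node_id) override {
        // Process audio from a specific participant
    }

    // Implement any other pure virtual methods your SDK version declares

private:
    std::ofstream pcmFile{"audio.pcm", std::ios::binary};
};

// Call after joining (for example, from onInMeeting)
void SubscribeToAudio() {
    IZoomSDKAudioRawDataHelper* audioHelper = GetAudioRawdataHelper();
    if (audioHelper) audioHelper->subscribe(new ZoomSDKAudioRawData());
}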
```
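
To fill in `onOneWayAudioRawDataReceived`, one option is to buffer PCM per `node_id` and drain it elsewhere. This sketch assumes that a different thread consumes the audio; `ParticipantAudioStore` is hypothetical.

```cpp
#include <cstddef>
#include <cstdint>
#include <mutex>
#include <unordered_map>
#include <utility>
#include <vector>

// Hypothetical store: accumulates PCM bytes per participant.
class ParticipantAudioStore {
public:
    // Copies the bytes.
    void Append(std::uint32_t nodeId, const char* data, std::size_t length) {
        std::lock_guard<std::mutex> lock(mutex_);
        auto& buffer = buffers_[nodeId];
        buffer.insert(buffer.end(), data, data + length);
    }

    // Removes and returns everything buffered for one participant.
    std::vector<char> Take(std::uint32_t nodeId) {
        std::lock_guard<std::mutex> lock(mutex_);
        const auto it = buffers_.find(nodeId);
        if (it == buffers_.end()) return {};
        std::vector<char> audio = std::move(it->second);
        buffers_.erase(it);
        return audio;
    }

private:
    std::mutex mutex_;
    std::unordered_map<std::uint32_t, std::vector<char>> buffers_;
};
```

The callback then only needs `store.Append(node_id, (const char*)data->GetBuffer(), data->GetBufferLen())`, which keeps slow work such as transcription out of it.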

### 6. GLib Main Loop

```cpp
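#include <glib.h>

void InitMeetingSDK();
void AuthMeetingSDK();

GMainLoop* loop;

gboolean timeout_callback(gpointer data) {
    return TRUE;  // Keep this timer active
}

int main(int argc, char* argv[]) {
    InitMeetingSDK();
    AuthMeetingSDK();

    // Keep the process alive while asynchronous SDK callbacks arrive
    loop = g_main_loop_new(NULL, FALSE);
    g_timeout_add(1000, timeout_callback, loop);  // Fires every 1000 ms
    g_main_loop_run(loop);  // Blocks until g_main_loop_quit(loop)

    g_main_loop_unref(loop);
    return 0;
}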
```
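
Nothing in this loop stops it cleanly. A minimal shutdown sketch, assuming the bot should exit on `SIGINT` (Ctrl+C) or `SIGTERM` (sent by `docker stop` by default): the handler sets a flag that the timer polls. The function names are hypothetical.

```cpp
#include <csignal>

// Written by the signal handler, read by the main loop.
volatile std::sig_atomic_t g_stopRequested = 0;

// Setting a sig_atomic_t flag is safe inside a signal handler.
extern "C" void HandleStopSignal(int) { g_stopRequested = 1; }

// Hypothetical helper: call once at startup.
void InstallStopHandlers() {
    std::signal(SIGINT, HandleStopSignal);
    std::signal(SIGTERM, HandleStopSignal);
}

// Hypothetical helper: poll from the timer callback.
bool StopRequested() { return g_stopRequested != 0; }
```

In `timeout_callback`, call `g_main_loop_quit(loop)` when `StopRequested()` returns true, then leave the meeting and close output files after `g_main_loop_run` returns.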

## Available Examples

| Example | Description |
|---------|-------------|
| **SkeletonExample** | Minimal join meeting - start here |
| **GetRawVideoAndAudioExample** | Subscribe to raw audio/video streams |
| **GetRawVideoAndAudioAPIExample** | API-based raw data access |
| **SendRawVideoAndAudioExample** | Send custom video/audio as virtual camera/mic |
| **ChatExample** | In-meeting chat functionality |
| **BreakoutExample** | Breakout room management |
| **AllInOneExample** | Complete demo with all features |
| **SendRawVideoAndAudioWithRTMSExample** | Raw data with RTMS integration |

## Detailed References

### High-Level Guides
- **[concepts/high-level-scenarios.md](concepts/high-level-scenarios.md)** - Production bot architectures (transcription, recording, AI assistant)
- **[meeting-sdk-bot.md](meeting-sdk-bot.md)** - Resilient bot pattern with retry logic

### Platform Guide
- **[references/linux-reference.md](references/linux-reference.md)** - Dependencies, Docker setup, troubleshooting

### Authentication
- **[../references/authorization.md](../references/authorization.md)** - SDK JWT generation
- **[../references/bot-authentication.md](../references/bot-authentication.md)** - Bot token types (ZAK, OBF, JWT)

### Features
- **[../references/breakout-rooms.md](../references/breakout-rooms.md)** - Programmatic breakout room management
- **[../references/ai-companion.md](../references/ai-companion.md)** - AI Companion controls

## Sample Repositories

| Repository | Description |
|------------|-------------|
| [meetingsdk-headless-linux-sample](https://github.com/zoom/meetingsdk-headless-linux-sample) | Official headless bot with Docker |
| [meetingsdk-linux-raw-recording-sample](https://github.com/zoom/meetingsdk-linux-raw-recording-sample) | Raw audio/video access |

## Playing Raw Video/Audio Files

Raw YUV/PCM files have no headers, so you must specify the format (frame size, pixel format, sample rate, channels) explicitly.

### Play Raw YUV Video
```bash
ffplay -video_size 640x360 -pixel_format yuv420p -f rawvideo video.yuv
```

### Convert YUV to MP4
```bash
ffmpeg -video_size 640x360 -pixel_format yuv420p -f rawvideo -i video.yuv -c:v libx264 output.mp4
```

### Play Raw PCM Audio
```bash
# If your ffplay build rejects -ac, use -ch_layout mono instead
ffplay -f s16le -ar 32000 -ac 1 audio.pcm
```

### Convert PCM to WAV
```bash
ffmpeg -f s16le -ar 32000 -ac 1 -i audio.pcm output.wav
```
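
A basic WAV file is the same PCM data behind a 44-byte header, so the bot can also produce one without ffmpeg. A sketch assuming 16-bit samples and less than 4 GB of audio; the helper names are hypothetical, and the output need not match ffmpeg's byte for byte.

```cpp
#include <cstdint>
#include <string>

// Hypothetical helper: appends the low `bytes` bytes of value, little-endian.
void AppendLE(std::string& out, std::uint32_t value, int bytes) {
    for (int i = 0; i < bytes; ++i) {
        out.push_back(static_cast<char>((value >> (8 * i)) & 0xFF));
    }
}

// Hypothetical helper: builds a 44-byte header for 16-bit PCM.
std::string MakeWavHeader(std::uint32_t dataBytes, std::uint32_t sampleRate = 32000,
                          std::uint32_t channels = 1) {
    const std::uint32_t blockAlign = channels * 2;  // bytes per sample frame

    std::string header = "RIFF";
    AppendLE(header, 36 + dataBytes, 4);           // file size minus 8 bytes
    header += "WAVEfmt ";
    AppendLE(header, 16, 4);                       // fmt chunk size
    AppendLE(header, 1, 2);                        // format tag 1 = integer PCM
    AppendLE(header, channels, 2);
    AppendLE(header, sampleRate, 4);
    AppendLE(header, sampleRate * blockAlign, 4);  // bytes per second
    AppendLE(header, blockAlign, 2);
    AppendLE(header, 16, 2);                       // bits per sample
    header += "data";
    AppendLE(header, dataBytes, 4);
    return header;
}
```

Write the header first, then the contents of `audio.pcm` unchanged.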

### Combine Video + Audio
```bash
ffmpeg -video_size 640x360 -pixel_format yuv420p -f rawvideo -i video.yuv \
       -f s16le -ar 32000 -ac 1 -i audio.pcm \
       -c:v libx264 -c:a aac -shortest output.mp4
```

**Key flags:**

| Flag | Description |
|------|-------------|
| `-video_size WxH` | Frame dimensions; must match the recorded stream (`GetStreamWidth()` x `GetStreamHeight()`; check the output filename if it includes them) |
| `-pixel_format yuv420p` | I420/YUV420 planar format |
| `-f rawvideo` | Raw video input (no container) |
| `-f s16le` | Signed 16-bit little-endian PCM |
| `-ar 32000` | Sample rate in Hz (Zoom uses 32 kHz) |
| `-ac 1` | Mono (use `-ac 2` for stereo) |
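
Raw video carries no timing, and ffmpeg assumes 25 fps for `rawvideo` input unless told otherwise, so combined files can drift out of sync. A sketch that estimates the average frame rate from the two file sizes, assuming both recordings cover the same interval and the video stays at one resolution; `EstimateFrameRate` is a hypothetical helper.

```cpp
#include <cstdint>

// Hypothetical helper: average fps = frame count / audio duration.
// Assumptions: I420 video at one even-sized resolution, 16-bit PCM audio.
double EstimateFrameRate(std::uint64_t yuvBytes, std::uint64_t width, std::uint64_t height,
                         std::uint64_t pcmBytes, std::uint64_t sampleRate = 32000,
                         std::uint64_t channels = 1) {
    const std::uint64_t frameBytes = width * height + 2 * ((width / 2) * (height / 2));
    const std::uint64_t bytesPerSecond = sampleRate * channels * 2;
    if (frameBytes == 0 || bytesPerSecond == 0 || pcmBytes == 0) return 0.0;

    const double frames = static_cast<double>(yuvBytes / frameBytes);  // whole frames only
    const double seconds = static_cast<double>(pcmBytes) / static_cast<double>(bytesPerSecond);
    return frames / seconds;
}
```

For example, 311,040,000 bytes of 640x360 video is 900 frames, and 3,840,000 bytes of mono audio is 60 seconds, giving 15 fps. Pass the result as `-framerate 15` before `-i video.yuv`.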

## Compilation Tips

> **Note**: These are general patterns - specific methods/types may vary by SDK version.

### Event Listener Interfaces
SDK event listener interfaces (`IMeetingServiceEvent`, `IMeetingParticipantsCtrlEvent`, etc.) have **many pure virtual methods**. You must implement ALL of them, even with empty bodies, or you'll get "invalid new-expression of abstract class type" errors. Always check the SDK headers for the complete list.
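
A small illustration with a hypothetical two-method interface standing in for an SDK listener. The `static_assert` lines report a missing override next to the class definition rather than at the `new` expression.

```cpp
#include <type_traits>

// Hypothetical stand-in for an SDK event interface.
struct MockMeetingEvent {
    virtual ~MockMeetingEvent() = default;
    virtual void onStatusChanged(int status) = 0;
    virtual void onWarning(int code) = 0;
};

// Omits onWarning, so `new IncompleteListener()` would not compile.
struct IncompleteListener : MockMeetingEvent {
    void onStatusChanged(int) override {}
};

// Implements every pure virtual method; an empty body is enough.
struct CompleteListener : MockMeetingEvent {
    void onStatusChanged(int status) override { lastStatus = status; }
    void onWarning(int) override {}
    int lastStatus = 0;
};

static_assert(std::is_abstract<IncompleteListener>::value, "still abstract");
static_assert(!std::is_abstract<CompleteListener>::value, "an override is missing");
```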

### Include Order Issues
Some SDK headers don't include their own dependencies. If you encounter undefined type errors (like `AudioType` or `time_t`), try:
- Adding standard library includes (`<ctime>`, `<cstdint>`) before SDK headers
- Including related SDK headers in dependency order
- Checking which header defines the missing type

### Method Signature Mismatches
Reference samples may have outdated method names. Always verify against the actual SDK header files - they are the authoritative source.
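
Marking every callback `override` turns a stale name into a compile error. This sketch uses hypothetical types to show what happens without it when the base method is not pure virtual: the code compiles, but the callback is never invoked.

```cpp
#include <string>

// Hypothetical interface whose callback has a default implementation.
struct MockDelegate {
    virtual ~MockDelegate() = default;
    virtual std::string onFrameReceived() { return "default"; }
};

// Uses an outdated name. Adding `override` here would fail to compile.
struct OutdatedDelegate : MockDelegate {
    std::string onFrame() { return "outdated"; }
};

// Matches the interface, and the compiler verifies that it does.
struct CurrentDelegate : MockDelegate {
    std::string onFrameReceived() override { return "current"; }
};

// Calls through the base type, as a library invoking a callback would.
std::string Dispatch(MockDelegate& delegate) { return delegate.onFrameReceived(); }
```

`Dispatch` returns `"default"` for `OutdatedDelegate` and `"current"` for `CurrentDelegate`.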

## Authentication Requirements (2026 Update)

> **Important**: Beginning **March 2, 2026**, apps joining meetings outside their account must be authorized.

Use one of:
- **App Privilege Token (OBF)** - Recommended for bots (`app_privilege_token` in JoinParam)
- **ZAK Token** - Zoom Access Key (`userZAK` in JoinParam)
- **On Behalf Token** - For specific use cases (`onBehalfToken` in JoinParam)
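
A sketch of choosing between `app_privilege_token` (recommended for bots) and `userZAK` before joining. `MockJoinParams` and `ApplyAuthToken` are hypothetical; the SDK's `JoinParam4WithoutLogin` declares these fields as `const zchar_t*`.

```cpp
#include <string>

// Hypothetical stand-in for the token fields of the join parameters.
struct MockJoinParams {
    const char* app_privilege_token = nullptr;
    const char* userZAK = nullptr;
};

// Hypothetical helper: sets one token field, preferring app_privilege_token.
// Stores raw pointers, so both strings must stay alive until Join() is called.
bool ApplyAuthToken(MockJoinParams& params, const std::string& appPrivilege,
                    const std::string& zak) {
    if (!appPrivilege.empty()) {
        params.app_privilege_token = appPrivilege.c_str();
        return true;
    }
    if (!zak.empty()) {
        params.userZAK = zak.c_str();
        return true;
    }
    return false;  // neither token is available
}
```

A `false` result lets the bot fail early with a clear message instead of attempting an unauthorized join.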

## Resources

- **Official docs**: https://developers.zoom.us/docs/meeting-sdk/linux/
- **API Reference**: https://marketplacefront.zoom.us/sdk/meeting/linux/index.html
- **Developer forum**: https://devforum.zoom.us/
- **SDK download**: https://marketplace.zoom.us/
