# Meeting SDK Bot (Linux)

Build resilient meeting bots that join Zoom meetings as visible participants using the Meeting SDK.

## Overview

Meeting SDK bots join as real participants (visible in the participant list) and can access raw audio/video data for recording, transcription, or AI processing.

**Use this approach when:**
- You need to be visible in the participant list
- You want to interact with meeting features (chat, reactions, etc.)
- You need local recording control
- You're processing your own meetings or have user consent

**Alternative:** See [rtms/examples/rtms-bot.md](../../rtms/examples/rtms-bot.md) for invisible, read-only access via RTMS.

## Architecture

```
┌─────────────────────────────────────────────────────────────────────┐
│                    MEETING SDK BOT FLOW                              │
└─────────────────────────────────────────────────────────────────────┘

┌─────────────────────────────────────────────────────────────────────┐
│ 1. Pre-Join: REST API                                               │
│    └── Get meeting schedule (number, password, start time)          │
│    └── Get OBF token for user (bot joins "on behalf of" user)       │
└────────────────────────────┬────────────────────────────────────────┘
                             │
                             ▼
┌─────────────────────────────────────────────────────────────────────┐
│ 2. Join with Retry (OBF requires owner present)                     │
│    └── Retry with configurable interval until owner joins           │
│    └── Circuit breaker: Stop after N attempts                       │
└────────────────────────────┬────────────────────────────────────────┘
                             │
                             ▼
┌─────────────────────────────────────────────────────────────────────┐
│ 3. Start Raw Recording (Meeting SDK singleton)                      │
│    └── IMeetingRecordingController::StartRawRecording()             │
│    └── Subscribe to raw audio/video                                 │
└────────────────────────────┬────────────────────────────────────────┘
                             │
                             ▼
┌─────────────────────────────────────────────────────────────────────┐
│ 4. Process Media Streams                                            │
│    └── Audio: PCM data via IZoomSDKAudioRawDataDelegate             │
│    └── Video: YUV420 frames via IZoomSDKVideoRawDataDelegate        │
└────────────────────────────┬────────────────────────────────────────┘
                             │
                             ▼
┌─────────────────────────────────────────────────────────────────────┐
│ 5. Mid-Meeting: Connection Monitoring                               │
│    └── Detect disconnections → Exponential backoff retry            │
│    └── Stop after N reconnection attempts                           │
└─────────────────────────────────────────────────────────────────────┘
```
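
The five stages can be modeled as a small state machine, which keeps retry and abort decisions in one place. This is a minimal sketch: `BotState`, `BotEvent`, and `nextState` are hypothetical names (not Meeting SDK types).

```cpp
// Hypothetical lifecycle model; none of these names come from the Meeting SDK
enum class BotState { PreJoin, Joining, StartingRecording, Processing, Reconnecting, Stopped };
enum class BotEvent { Succeeded, Failed, Disconnected, GaveUp };

BotState nextState(BotState state, BotEvent event) {
    // Circuit breaker: running out of attempts stops the bot from any state
    if (event == BotEvent::GaveUp) {
        return BotState::Stopped;
    }

    switch (state) {
        case BotState::PreJoin:
            // No meeting info or OBF token means the bot cannot proceed
            return event == BotEvent::Succeeded ? BotState::Joining : BotState::Stopped;
        case BotState::Joining:
            // Stay here and retry until the owner is present
            return event == BotEvent::Succeeded ? BotState::StartingRecording : BotState::Joining;
        case BotState::StartingRecording:
            if (event == BotEvent::Disconnected) {
                return BotState::Reconnecting;
            }
            return event == BotEvent::Succeeded ? BotState::Processing : BotState::Stopped;
        case BotState::Processing:
            return event == BotEvent::Disconnected ? BotState::Reconnecting : BotState::Processing;
        case BotState::Reconnecting:
            // The Step 3 handler starts raw recording on MEETING_STATUS_INMEETING
            return event == BotEvent::Succeeded ? BotState::StartingRecording : BotState::Reconnecting;
        case BotState::Stopped:
            return BotState::Stopped;
    }
    return BotState::Stopped;
}
```

Because the transition function has no SDK dependency, it can be unit-tested without joining a meeting.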

## Skills Required

| Skill | Purpose |
|-------|---------|
| **zoom-rest-api** | Get meeting schedule, retrieve OBF token |
| **zoom-meeting-sdk** (Linux) | Join meeting, control recording, access raw media |

## Choose the Recording Mode

| Goal | Primary path | Skills |
|------|--------------|--------|
| Bot writes its own audio/video files | `StartRawRecording()` + raw audio/video delegates | `zoom-meeting-sdk` (Linux) |
| Zoom-hosted MP4/M4A/transcript assets after meeting end | Meeting/account cloud recording settings + `recording.completed` webhook + recordings download API | `zoom-rest-api` + `zoom-webhooks` |

Use raw recording when the bot must process or persist media itself. Use the cloud-recording path when the requirement is post-meeting retrieval of Zoom-managed recording assets.

## Automatic Join + Recording Flow

```text
zoom-rest-api
  -> get meeting metadata
  -> get OBF or ZAK token
Meeting SDK Linux bot
  -> join with retry
  -> CanStartRawRecording()
  -> StartRawRecording()
  -> subscribe raw audio/video
  -> write PCM/YUV or forward to AI pipeline
Optional post-meeting cloud path
  -> zoom-webhooks recording.completed
  -> zoom-rest-api recordings download
```

## Prerequisites

- Zoom Meeting SDK v5.15+ (Linux)
- Meeting SDK JWT credentials (SDK Key + Secret)
- Server-to-Server OAuth app or OAuth app for REST API access
- REST API scopes: `meeting:read`, `user:read`, optionally `meeting:write` if triggering meetings
- Raw Data entitlement enabled (Admin → Account Settings → Meeting → "Allow access to raw data")

## Configuration

### Retry Parameters (Customizable)

```cpp
#include <cstdlib>  // getenv, atoi

// config.h or environment variables
struct BotConfig {
    // Join retry (waiting for owner to be present)
    int join_retry_attempts = 5;          // Max join attempts (default: 5)
    int join_retry_interval_ms = 60000;   // Constant interval: 60s (default: 1min)
    
    // Mid-meeting reconnection (network failures)
    int reconnect_max_attempts = 3;       // Max reconnection attempts (default: 3)
    int reconnect_base_delay_ms = 2000;   // Initial delay: 2s (default: 2s)
    // Exponential backoff: 2s, 4s, 8s...
    
    // Meeting schedule polling (if webhook unavailable)
    int schedule_poll_interval_ms = 30000; // Poll every 30s (default: 30s)
    
    // Timeout settings
    int auth_timeout_ms = 10000;          // SDK auth timeout (default: 10s)
    int join_timeout_ms = 30000;          // Single join attempt timeout (default: 30s)
};

// Load from environment variables (recommended for production)
BotConfig loadConfig() {
    BotConfig cfg;
    
    // Override defaults from env vars if present
    const char* env;
    
    if ((env = getenv("BOT_JOIN_RETRY_ATTEMPTS"))) {
        cfg.join_retry_attempts = atoi(env);
    }
    if ((env = getenv("BOT_JOIN_RETRY_INTERVAL_MS"))) {
        cfg.join_retry_interval_ms = atoi(env);
    }
    if ((env = getenv("BOT_RECONNECT_MAX_ATTEMPTS"))) {
        cfg.reconnect_max_attempts = atoi(env);
    }
    if ((env = getenv("BOT_RECONNECT_BASE_DELAY_MS"))) {
        cfg.reconnect_base_delay_ms = atoi(env);
    }
    
    return cfg;
}
```
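
`atoi` accepts bad input silently: `"abc"` becomes 0 and `"60s"` becomes 60. A stricter reader can fall back to the default instead. This is a minimal sketch; `readPositiveIntEnv` is a hypothetical helper, and it assumes every retry setting must be a positive integer.

```cpp
#include <cerrno>
#include <climits>
#include <cstdlib>

// Hypothetical helper: returns the env var as a positive int, or `fallback`
// if it is unset, empty, non-numeric, non-positive, or out of range
int readPositiveIntEnv(const char* name, int fallback) {
    const char* text = std::getenv(name);
    if (!text || *text == '\0') {
        return fallback;
    }

    errno = 0;
    char* end = nullptr;
    long value = std::strtol(text, &end, 10);

    // `end` must reach the terminator, so trailing text such as "60s" is rejected
    if (errno == ERANGE || *end != '\0' || value <= 0 || value > INT_MAX) {
        return fallback;
    }
    return static_cast<int>(value);
}
```

Each override in `loadConfig()` then becomes one line, for example `cfg.join_retry_attempts = readPositiveIntEnv("BOT_JOIN_RETRY_ATTEMPTS", cfg.join_retry_attempts);`.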

### Customization Guide

| Parameter | Default | When to Increase | When to Decrease |
|-----------|---------|------------------|------------------|
| `join_retry_attempts` | 5 | High-priority meetings, owner often late | Testing, short-lived meetings |
| `join_retry_interval_ms` | 60000 (1min) | Meetings with long pre-join buffer | Need faster failure detection |
| `reconnect_max_attempts` | 3 | Unstable networks, critical meetings | Batch processing, cost-sensitive |
| `reconnect_base_delay_ms` | 2000 (2s) | High network latency (international) | Local network, low latency |

**Recommended Ranges:**
- Join retry attempts: 3-10
- Join retry interval: 30s-5min
- Reconnect attempts: 2-5
- Reconnect base delay: 1s-5s
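
These ranges can be checked at startup so a mistyped value shows up in the logs. This is a minimal sketch; `rangeWarnings` is a hypothetical helper, and it assumes out-of-range values should produce a warning rather than be rejected.

```cpp
#include <string>
#include <vector>

// Hypothetical helper: one message per setting outside its recommended range
std::vector<std::string> rangeWarnings(int joinAttempts, int joinIntervalMs,
                                       int reconnectAttempts, int reconnectBaseMs) {
    std::vector<std::string> warnings;

    // Records a warning when `value` is outside the inclusive range [low, high]
    auto check = [&warnings](const std::string& name, int value, int low, int high) {
        if (value < low || value > high) {
            warnings.push_back(name + "=" + std::to_string(value) + " is outside " +
                               std::to_string(low) + "-" + std::to_string(high));
        }
    };

    check("join_retry_attempts", joinAttempts, 3, 10);
    check("join_retry_interval_ms", joinIntervalMs, 30000, 300000);  // 30s-5min
    check("reconnect_max_attempts", reconnectAttempts, 2, 5);
    check("reconnect_base_delay_ms", reconnectBaseMs, 1000, 5000);   // 1s-5s
    return warnings;
}
```

Warning instead of rejecting leaves room for fail-fast development settings, which sit below the recommended ranges on purpose.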

**Examples:**

```bash
# High-priority production bot (aggressive retries)
export BOT_JOIN_RETRY_ATTEMPTS=10
export BOT_JOIN_RETRY_INTERVAL_MS=30000  # 30s
export BOT_RECONNECT_MAX_ATTEMPTS=5
export BOT_RECONNECT_BASE_DELAY_MS=1000  # 1s

# Cost-sensitive batch processing (conservative)
export BOT_JOIN_RETRY_ATTEMPTS=3
export BOT_JOIN_RETRY_INTERVAL_MS=120000  # 2min
export BOT_RECONNECT_MAX_ATTEMPTS=2
export BOT_RECONNECT_BASE_DELAY_MS=5000   # 5s

# Development/testing (fail fast)
export BOT_JOIN_RETRY_ATTEMPTS=2
export BOT_JOIN_RETRY_INTERVAL_MS=10000   # 10s
export BOT_RECONNECT_MAX_ATTEMPTS=1
export BOT_RECONNECT_BASE_DELAY_MS=1000   # 1s
```
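
To compare profiles, it helps to estimate how long the bot may keep trying before it gives up. This is a rough upper bound, assuming every attempt uses the full `join_timeout_ms` and the bot sleeps between attempts but not after the last one; `maxJoinWaitMs` is a hypothetical helper.

```cpp
#include <cstdint>

// Hypothetical helper: upper bound on time spent in the join phase
std::int64_t maxJoinWaitMs(int attempts, int intervalMs, int timeoutMs) {
    if (attempts <= 0) {
        return 0;
    }
    // N attempts that each time out, with N - 1 sleeps between them
    return static_cast<std::int64_t>(attempts) * timeoutMs +
           static_cast<std::int64_t>(attempts - 1) * intervalMs;
}
```

With the defaults (5 attempts, 60s interval, 30s timeout) the bound is 5 × 30s + 4 × 60s = 390s. If each attempt fails quickly, the window shrinks toward the 240s spent sleeping, which is roughly how late the owner can arrive.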

## Step 1: Get Meeting Info + OBF Token (REST API)

### Get Meeting Schedule

```bash
# Get meeting details
curl "https://api.zoom.us/v2/meetings/{meetingId}" \
  -H "Authorization: Bearer YOUR_ACCESS_TOKEN"
```

**Response:**
```json
{
  "id": 1234567890,
  "topic": "Team Standup",
  "start_time": "2026-02-09T15:00:00Z",
  "password": "abc123",
  "pmi": false
}
```

**Store:** meeting number (`id`), password (`password`), and start time (`start_time`).
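
The start time can be used to delay the first join attempt. This is a minimal sketch, assuming `start_time` always has the UTC form shown in the response (`YYYY-MM-DDTHH:MM:SSZ`); `parseStartTime` and `secondsUntilStart` are hypothetical helpers, and `timegm` comes from glibc rather than standard C++.

```cpp
#include <ctime>
#include <iomanip>
#include <optional>
#include <sstream>
#include <string>

// Hypothetical helper: parses "YYYY-MM-DDTHH:MM:SSZ" into a Unix timestamp
std::optional<std::time_t> parseStartTime(const std::string& text) {
    std::tm parts{};
    std::istringstream in(text);
    in >> std::get_time(&parts, "%Y-%m-%dT%H:%M:%S");

    // Assumption: the value ends in 'Z' (UTC); anything else is rejected
    if (in.fail() || in.get() != 'Z') {
        return std::nullopt;
    }
    return timegm(&parts);  // Interprets the fields as UTC, unlike mktime
}

// Hypothetical helper: seconds to wait before the first join (0 if already started)
long secondsUntilStart(std::time_t start, std::time_t now) {
    return start > now ? static_cast<long>(start - now) : 0;
}
```

Waiting until the start time avoids spending join attempts on a meeting that has not begun.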

### Get OBF Token

The bot joins "on behalf of" a Zoom user, so it needs that user's On Behalf Of (OBF) token:

```bash
# Get OBF token for user
curl -X POST "https://api.zoom.us/v2/users/{userId}/token?type=obf&ttl=7200" \
  -H "Authorization: Bearer YOUR_ACCESS_TOKEN"
```

**Response:**
```json
{
  "token": "eyJhbGc...",
  "expire_in": 7200
}
```

**CRITICAL:** The bot cannot join until the **owner** (the user whose OBF token you're using) is present in the meeting. This is why retry logic is essential.

**If either REST API call fails:** ABORT. The bot cannot join without the meeting info and the OBF token.

## Step 2: Join Meeting with Retry Logic

### Join Implementation

```cpp
#include <chrono>
#include <thread>

class MeetingBot {
private:
    BotConfig config;
    IMeetingService* meetingService;
    bool joinSuccessful = false;
    bool ownerNotPresentError = false;
    
public:
    // Attempt to join with retry logic
    bool joinMeetingWithRetry(
        uint64_t meetingNumber,
        const string& password,
        const string& obfToken,
        const string& botDisplayName
    ) {
        for (int attempt = 1; attempt <= config.join_retry_attempts; attempt++) {
            cout << "[JOIN] Attempt " << attempt << "/" 
                 << config.join_retry_attempts << endl;
            
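            // Clear the previous attempt's result so the wait does not return early
            {
                std::lock_guard<std::mutex> lock(callbackMutex);
                joinSuccessful = false;
                ownerNotPresentError = false;
            }
            
            // Attempt join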
            JoinParam joinParam;
            joinParam.userType = SDK_UT_WITHOUT_LOGIN;
            
            JoinParam4WithoutLogin& param = joinParam.param.withoutloginuserJoin;
            param.meetingNumber = meetingNumber;
            param.userName = botDisplayName.c_str();
            param.psw = password.c_str();
            param.isVideoOff = true;   // Bots typically don't send video
            param.isAudioOff = false;  // Need audio for transcription
            param.app_privilege_token = obfToken.c_str();  // OBF token
            
            SDKError err = meetingService->Join(joinParam);
            
            if (err != SDKERR_SUCCESS) {
                cerr << "[JOIN] Join() call failed: " << err << endl;
                
                // Check if it's a retriable error
                if (shouldRetryJoin(err)) {
                    if (attempt < config.join_retry_attempts) {
                        cout << "[JOIN] Retrying in " 
                             << (config.join_retry_interval_ms / 1000) 
                             << "s..." << endl;
                        this_thread::sleep_for(
                            chrono::milliseconds(config.join_retry_interval_ms)
                        );
                        continue;
                    }
                }
                
                // Non-retriable error or out of attempts
                cerr << "[JOIN] Giving up after " << attempt << " attempts" << endl;
                return false;
            }
            
            // Join() call succeeded, wait for callback
            if (waitForJoinCallback()) {
                cout << "[JOIN] Successfully joined meeting!" << endl;
                return true;
            } else {
                cerr << "[JOIN] Join callback indicated failure" << endl;
                
                // If owner not present, retry
                if (ownerNotPresentError && attempt < config.join_retry_attempts) {
                    cout << "[JOIN] Owner not present. Retrying in " 
                         << (config.join_retry_interval_ms / 1000) << "s..." << endl;
                    this_thread::sleep_for(
                        chrono::milliseconds(config.join_retry_interval_ms)
                    );
                    continue;
                }
            }
        }
        
        cerr << "[JOIN] Failed to join after " 
             << config.join_retry_attempts << " attempts" << endl;
        return false;
    }
    
private:
    bool shouldRetryJoin(SDKError err) {
        switch (err) {
            case SDKERR_WRONG_USAGE:
            case SDKERR_INVALID_PARAMETER:
            case SDKERR_MODULE_LOAD_FAILED:
                return false;  // Configuration errors, don't retry
            
            case SDKERR_NETWORK_ERROR:
            case SDKERR_SERVICE_FAILED:
                return true;   // Network/server issues, retry
            
            default:
                return true;   // Unknown error, retry to be safe
        }
    }
    
    bool waitForJoinCallback() {
        // Block until onMeetingStatusChanged reports success or "owner not present",
        // or until join_timeout_ms elapses. Do not call this on the thread that
        // delivers SDK callbacks, or the callback cannot run while this waits.
        
        std::unique_lock<std::mutex> lock(callbackMutex);
        bool success = callbackCV.wait_for(
            lock,
            std::chrono::milliseconds(config.join_timeout_ms),
            [this]{ return joinSuccessful || ownerNotPresentError; }
        );
        
        return success && joinSuccessful;
    }
    
public:
    // Callback from SDK
    void onMeetingStatusChanged(MeetingStatus status, int iResult) {
        std::lock_guard<std::mutex> lock(callbackMutex);
        
        if (status == MEETING_STATUS_INMEETING) {
            joinSuccessful = true;
            callbackCV.notify_one();
        } else if (status == MEETING_STATUS_FAILED) {
            // Check error code for "owner not present"
            if (iResult == MEETING_FAIL_OBF_OWNER_NOT_IN_MEETING) {
                ownerNotPresentError = true;
            }
            joinSuccessful = false;
            callbackCV.notify_one();
        }
    }
    
private:
    std::mutex callbackMutex;
    std::condition_variable callbackCV;
};
```

### Common Join Errors

| Error Code | Meaning | Action |
|------------|---------|--------|
| `MEETING_FAIL_OBF_OWNER_NOT_IN_MEETING` | OBF token owner not in meeting yet | RETRY (owner might join soon) |
| `MEETING_FAIL_MEETING_NOT_EXIST` | Meeting not started | RETRY if before end time |
| `MEETING_FAIL_INCORRECT_MEETING_NUMBER` | Wrong meeting ID | ABORT (config error) |
| `MEETING_FAIL_MEETING_NOT_START` | Meeting hasn't started | RETRY until start time |
| `MEETING_FAIL_INVALID_TOKEN` | OBF token invalid/expired | ABORT (need new token) |
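
The table maps directly to a decision function. This is a minimal sketch: `JoinFailure`, `JoinAction`, and `decideJoinAction` are hypothetical stand-ins for the SDK error codes, and `lateStartGrace` is an added assumption for hosts who start late.

```cpp
#include <ctime>

// Hypothetical app-level enums; map the SDK's iResult codes onto JoinFailure
enum class JoinFailure {
    OwnerNotInMeeting,
    MeetingNotExist,
    IncorrectMeetingNumber,
    MeetingNotStarted,
    InvalidToken
};
enum class JoinAction { Retry, Abort };

JoinAction decideJoinAction(JoinFailure failure, std::time_t now,
                            std::time_t start, std::time_t end,
                            std::time_t lateStartGrace = 0) {
    switch (failure) {
        case JoinFailure::OwnerNotInMeeting:
            return JoinAction::Retry;  // Owner might join soon
        case JoinFailure::MeetingNotExist:
            return now < end ? JoinAction::Retry : JoinAction::Abort;
        case JoinFailure::MeetingNotStarted:
            // Assumption: optionally keep trying for a grace period past the start time
            return now < start + lateStartGrace ? JoinAction::Retry : JoinAction::Abort;
        case JoinFailure::IncorrectMeetingNumber:  // Config error
        case JoinFailure::InvalidToken:            // Needs a new token first
            return JoinAction::Abort;
    }
    return JoinAction::Abort;
}
```

A `Retry` result still counts against `join_retry_attempts`, so the circuit breaker applies to every retriable error.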

## Step 3: Start Raw Recording

Once joined, check that raw recording is permitted, then start it to gain access to raw audio/video:

```cpp
void onMeetingStatusChanged(MeetingStatus status, int iResult) {
    if (status == MEETING_STATUS_INMEETING) {
        cout << "[BOT] Joined successfully, starting raw recording..." << endl;
        
        // Get recording controller
        IMeetingRecordingController* recordCtrl = 
            meetingService->GetMeetingRecordingController();
        
        if (!recordCtrl) {
            cerr << "[BOT] Failed to get recording controller" << endl;
            return;
        }
        
        // Check permission
        SDKError canRecord = recordCtrl->CanStartRawRecording();
        if (canRecord != SDKERR_SUCCESS) {
            cerr << "[BOT] Cannot start raw recording: " << canRecord << endl;
            cerr << "[BOT] Check: Raw Data entitlement enabled in Admin settings?" << endl;
            return;
        }
        
        // Start raw recording (enables raw data flow)
        SDKError err = recordCtrl->StartRawRecording();
        if (err != SDKERR_SUCCESS) {
            cerr << "[BOT] StartRawRecording failed: " << err << endl;
            return;
        }
        
        cout << "[BOT] Raw recording started, subscribing to media..." << endl;
        
        // Subscribe to audio/video
        subscribeToRawMedia();
    }
}
```

**IMPORTANT:** `StartRawRecording()` does NOT create a file. It enables access to raw audio/video data streams.

### Manage Recording Lifecycle Explicitly

The bot should treat raw recording as a capability switch plus media subscriptions:

```cpp
class RecordingSession {
public:
    void start(IMeetingService* meetingService) {
        auto* recordCtrl = meetingService->GetMeetingRecordingController();
        if (!recordCtrl) {
            throw std::runtime_error("recording_controller_unavailable");
        }

        SDKError canRecord = recordCtrl->CanStartRawRecording();
        if (canRecord != SDKERR_SUCCESS) {
            throw std::runtime_error("raw_recording_not_permitted");
        }

        SDKError err = recordCtrl->StartRawRecording();
        if (err != SDKERR_SUCCESS) {
            throw std::runtime_error("start_raw_recording_failed");
        }

        audioHelper = GetAudioRawdataHelper();
        audioHelper->subscribe(&audioDelegate, true);

        createRenderer(&videoRenderer, &videoDelegate);
        videoRenderer->setRawDataResolution(ZoomSDKResolution_720P);
        videoRenderer->subscribe(activeUserId, RAW_DATA_TYPE_VIDEO);
    }

    void stop(IMeetingService* meetingService) {
        if (audioHelper) {
            audioHelper->unSubscribe();
        }
        if (videoRenderer) {
            videoRenderer->unSubscribe();
        }

        auto* recordCtrl = meetingService->GetMeetingRecordingController();
        if (recordCtrl) {
            recordCtrl->StopRawRecording();
        }
    }

private:
    IZoomSDKAudioRawDataHelper* audioHelper = nullptr;
    IZoomSDKRenderer* videoRenderer = nullptr;
    MyAudioDelegate audioDelegate;
    MyVideoDelegate videoDelegate;
    uint32_t activeUserId = 0;
};
```

Persisting a recording is your job after raw data arrives. Typical outputs are:

- PCM audio -> WAV/FLAC encoder or streaming transcription pipeline
- YUV420 video -> FFmpeg transcode to MP4 or frame-by-frame CV pipeline
- Mixed bot pipeline -> raw capture first, then post-process after leave
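
For the PCM -> WAV case, the captured bytes only need a 44-byte header. This is a minimal sketch, assuming 16-bit little-endian PCM; `makeWav` and its helpers are hypothetical, and the sample rate and channel count should be taken from the audio data the SDK delivers.

```cpp
#include <cstdint>
#include <vector>

// Appends the low `bytes` bytes of `value` in little-endian order
static void putLE(std::vector<std::uint8_t>& out, std::uint32_t value, int bytes) {
    for (int i = 0; i < bytes; ++i) {
        out.push_back(static_cast<std::uint8_t>(value >> (8 * i)));
    }
}

// Appends a four-character RIFF chunk tag
static void putTag(std::vector<std::uint8_t>& out, const char* tag) {
    out.insert(out.end(), tag, tag + 4);
}

// Hypothetical helper: wraps raw PCM in a WAV container (assumes 16-bit samples)
std::vector<std::uint8_t> makeWav(const std::vector<std::uint8_t>& pcm,
                                  std::uint32_t sampleRate, std::uint16_t channels) {
    const std::uint32_t bitsPerSample = 16;
    const std::uint32_t blockAlign = channels * bitsPerSample / 8;
    const auto dataSize = static_cast<std::uint32_t>(pcm.size());

    std::vector<std::uint8_t> wav;
    wav.reserve(44 + pcm.size());

    putTag(wav, "RIFF");
    putLE(wav, 36 + dataSize, 4);            // File size minus the first 8 bytes
    putTag(wav, "WAVE");

    putTag(wav, "fmt ");
    putLE(wav, 16, 4);                       // fmt chunk size
    putLE(wav, 1, 2);                        // Format 1 = uncompressed PCM
    putLE(wav, channels, 2);
    putLE(wav, sampleRate, 4);
    putLE(wav, sampleRate * blockAlign, 4);  // Bytes per second
    putLE(wav, blockAlign, 2);
    putLE(wav, bitsPerSample, 2);

    putTag(wav, "data");
    putLE(wav, dataSize, 4);
    wav.insert(wav.end(), pcm.begin(), pcm.end());
    return wav;
}
```

For long meetings, stream PCM to disk and fill in the two size fields after the bot leaves instead of holding the whole recording in memory.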

## Step 4: Subscribe to Raw Audio/Video

```cpp
void subscribeToRawMedia() {
    // Subscribe to raw audio
    IZoomSDKAudioRawDataDelegate* audioDelegate = new MyAudioDelegate();
    SDKError audioErr = meetingService->GetMeetingAudioController()
        ->GetMeetingAudioHelper()
        ->subscribe(audioDelegate, true);  // true = mixed audio
    
    if (audioErr != SDKERR_SUCCESS) {
        cerr << "[AUDIO] Subscribe failed: " << audioErr << endl;
    } else {
        cout << "[AUDIO] Subscribed to mixed audio" << endl;
    }
    
    // Subscribe to raw video
    IZoomSDKVideoRawDataDelegate* videoDelegate = new MyVideoDelegate();
    SDKError videoErr = meetingService->GetMeetingVideoController()
        ->GetMeetingVideoHelper()
        ->subscribe(videoDelegate);
    
    if (videoErr != SDKERR_SUCCESS) {
        cerr << "[VIDEO] Subscribe failed: " << videoErr << endl;
    } else {
        cout << "[VIDEO] Subscribed to video streams" << endl;
    }
}
```
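
Inside the video delegate, each YUV420 frame can be copied into one contiguous buffer before it is written to disk or queued for a worker. This is a minimal sketch, assuming planar I420 data with tightly packed rows (no padding); `i420FrameSize` and `packI420Frame` are hypothetical helpers.

```cpp
#include <cstddef>
#include <vector>

// One full-size Y plane plus two chroma planes at half width and half height
std::size_t i420FrameSize(std::size_t width, std::size_t height) {
    const std::size_t chroma = ((width + 1) / 2) * ((height + 1) / 2);
    return width * height + 2 * chroma;
}

// Hypothetical helper: copies the planes into one buffer in Y, U, V order
// Assumption: rows are tightly packed (stride equals plane width)
std::vector<char> packI420Frame(const char* y, const char* u, const char* v,
                                std::size_t width, std::size_t height) {
    const std::size_t lumaSize = width * height;
    const std::size_t chromaSize = ((width + 1) / 2) * ((height + 1) / 2);

    std::vector<char> frame;
    frame.reserve(i420FrameSize(width, height));
    frame.insert(frame.end(), y, y + lumaSize);
    frame.insert(frame.end(), u, u + chromaSize);
    frame.insert(frame.end(), v, v + chromaSize);
    return frame;
}
```

A 1280x720 frame is 1,382,400 bytes, so raw video grows quickly. Frames appended to a file at a constant resolution can be transcoded with something like `ffmpeg -f rawvideo -pixel_format yuv420p -video_size 1280x720 -framerate 30 -i frames.yuv out.mp4` (the file names and frame rate are assumptions).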

### Cloud Recording Alternative

If the requirement is **Zoom-managed cloud recording** instead of raw media capture, use Meeting SDK only for the joining bot and use API/webhook skills for the recording workflow:

```bash
curl -X POST "https://api.zoom.us/v2/users/{userId}/meetings" \
  -H "Authorization: Bearer YOUR_ACCESS_TOKEN" \
  -H "Content-Type: application/json" \
  -d '{
    "topic": "Bot Recorded Meeting",
    "type": 2,
    "start_time": "2026-03-06T18:00:00Z",
    "settings": {
      "auto_recording": "cloud"
    }
  }'
```

Then subscribe to `recording.completed` and download assets through the recordings APIs:

- `zoom-webhooks` -> receive `recording.completed`
- `zoom-rest-api` -> `GET /meetings/{meetingId}/recordings` or `GET /users/{userId}/recordings`

Use this path when the desired output is Zoom-hosted MP4/M4A/transcript files rather than bot-owned raw PCM/YUV.
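
The recordings URL can be built from a numeric meeting ID or a meeting UUID; Zoom's REST API expects a UUID that starts with `/` or contains `//` to be URL-encoded twice. This is a minimal sketch; `percentEncode` and `recordingsUrl` are hypothetical helpers.

```cpp
#include <cctype>
#include <string>

// Percent-encodes every byte except the RFC 3986 unreserved characters
std::string percentEncode(const std::string& text) {
    static const char hex[] = "0123456789ABCDEF";
    std::string out;
    for (unsigned char c : text) {
        if (std::isalnum(c) || c == '-' || c == '.' || c == '_' || c == '~') {
            out.push_back(static_cast<char>(c));
        } else {
            out.push_back('%');
            out.push_back(hex[c >> 4]);
            out.push_back(hex[c & 0x0F]);
        }
    }
    return out;
}

// Hypothetical helper: URL for GET /meetings/{meetingId}/recordings
std::string recordingsUrl(const std::string& meetingIdOrUuid) {
    std::string encoded = percentEncode(meetingIdOrUuid);

    // Encode a second time when the UUID starts with "/" or contains "//"
    const bool startsWithSlash = meetingIdOrUuid.rfind("/", 0) == 0;
    if (startsWithSlash || meetingIdOrUuid.find("//") != std::string::npos) {
        encoded = percentEncode(encoded);
    }
    return "https://api.zoom.us/v2/meetings/" + encoded + "/recordings";
}
```

Numeric IDs pass through unchanged, so the same helper covers both cases.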

## Step 5: Mid-Meeting Reconnection

### Connection Monitoring

```cpp
class MeetingBot {
private:
    BotConfig config;
    int reconnectionAttempt = 0;
    
public:
    void onMeetingStatusChanged(MeetingStatus status, int iResult) {
        switch (status) {
            case MEETING_STATUS_RECONNECTING:
                cout << "[BOT] Connection lost, SDK is reconnecting..." << endl;
                break;
                
            case MEETING_STATUS_FAILED:
            case MEETING_STATUS_DISCONNECTING:
                handleDisconnection(iResult);
                break;
                
            case MEETING_STATUS_INMEETING:
                // Reconnection successful
                if (reconnectionAttempt > 0) {
                    cout << "[BOT] Reconnected successfully!" << endl;
                    reconnectionAttempt = 0;  // Reset counter
                }
                break;
                
            default:
                break;  // Other statuses need no reconnection handling
        }
    }
    
private:
    void handleDisconnection(int errorCode) {
        reconnectionAttempt++;
        
        cout << "[RECONNECT] Disconnected (error: " << errorCode 
             << "), attempt " << reconnectionAttempt << "/"
             << config.reconnect_max_attempts << endl;
        
        if (reconnectionAttempt >= config.reconnect_max_attempts) {
            cerr << "[RECONNECT] Giving up after " 
                 << reconnectionAttempt << " attempts" << endl;
            cleanup();
            notifyFailure("Max reconnection attempts exceeded");
            return;
        }
        
        // Exponential backoff: 2s, 4s, 8s...
        int delay_ms = config.reconnect_base_delay_ms 
                       * (1 << (reconnectionAttempt - 1));
        
        cout << "[RECONNECT] Retrying in " << (delay_ms / 1000) << "s..." << endl;
        
        // Schedule reconnection
        std::thread([this, delay_ms]() {
            std::this_thread::sleep_for(std::chrono::milliseconds(delay_ms));
            attemptRejoin();
        }).detach();
    }
    
    void attemptRejoin() {
        // Re-use same meeting number, password, OBF token
        // If OBF token expired, fetch new one from REST API first
        
        if (isOBFTokenExpired()) {
            cout << "[RECONNECT] OBF token expired, fetching new one..." << endl;
            cachedOBFToken = fetchOBFTokenFromAPI(USER_ID);  // App-provided REST helper
        }
        
        // Call join again
        bool success = joinMeetingWithRetry(
            cachedMeetingNumber,
            cachedPassword,
            cachedOBFToken,
            cachedBotName
        );
        
        if (!success) {
            cerr << "[RECONNECT] Rejoin failed" << endl;
            cleanup();
            notifyFailure("Reconnection failed");
        }
    }
};
```

### Customizing Reconnection Behavior

```cpp
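// Pick one: each example replaces the delay_ms calculation in handleDisconnection()
// std::min needs <algorithm>; rand needs <cstdlib>

// Example: Linear backoff instead of exponential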
int delay_ms = config.reconnect_base_delay_ms * reconnectionAttempt;

// Example: Capped exponential backoff (max 30s)
int delay_ms = std::min(
    config.reconnect_base_delay_ms * (1 << (reconnectionAttempt - 1)),
    30000  // Cap at 30s
);

// Example: Jittered backoff (avoid thundering herd)
int base_delay = config.reconnect_base_delay_ms * (1 << (reconnectionAttempt - 1));
int jitter = rand() % 1000;  // Random 0-1000ms
int delay_ms = base_delay + jitter;
```
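
The cap and the jitter can be combined. This is a minimal sketch; `backoffDelayMs` is a hypothetical helper that swaps `rand()` for `<random>` and replaces the bit shift with a doubling loop that stops at the cap, so a large attempt count cannot overflow.

```cpp
#include <algorithm>
#include <cstdint>
#include <random>

// Hypothetical helper: capped exponential backoff plus 0..jitterMs of jitter
// `attempt` is 1-based, matching reconnectionAttempt
int backoffDelayMs(int attempt, int baseMs, int capMs, int jitterMs, std::mt19937& rng) {
    std::int64_t delay = baseMs;

    // Double once per previous attempt, stopping as soon as the cap is reached
    for (int i = 1; i < attempt && delay < capMs; ++i) {
        delay *= 2;
    }
    delay = std::min<std::int64_t>(delay, capMs);

    // Jitter is added after the cap so capped bots still spread out
    std::uniform_int_distribution<int> jitter(0, jitterMs);
    return static_cast<int>(delay) + jitter(rng);
}
```

With a 2s base, a 30s cap, and no jitter, the delays run 2s, 4s, 8s, 16s, 30s, 30s. Seed the generator once per process (for example `std::mt19937 rng{std::random_device{}()};`) so that bots do not share the same jitter.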

## Recording Fallback: Local vs Cloud

If raw recording fails, fall back to local or cloud recording:

```cpp
void startRecordingWithFallback() {
    IMeetingRecordingController* ctrl = 
        meetingService->GetMeetingRecordingController();
    
    // Try raw recording first
    if (ctrl->CanStartRawRecording() == SDKERR_SUCCESS) {
        SDKError err = ctrl->StartRawRecording();
        if (err == SDKERR_SUCCESS) {
            cout << "[RECORDING] Using raw recording" << endl;
            return;
        }
    }
    
    // Fallback: Local recording
    if (ctrl->CanStartRecording(true) == SDKERR_SUCCESS) {
        SDKError err = ctrl->StartRecording(
            chrono::system_clock::now(),
            "/tmp/bot_recording.mp4"
        );
        if (err == SDKERR_SUCCESS) {
            cout << "[RECORDING] Using local recording" << endl;
            return;
        }
    }
    
    // Fallback: Cloud recording
    if (ctrl->CanStartCloudRecording() == SDKERR_SUCCESS) {
        SDKError err = ctrl->StartCloudRecording();
        if (err == SDKERR_SUCCESS) {
            cout << "[RECORDING] Using cloud recording" << endl;
            return;
        }
    }
    
    cerr << "[RECORDING] All recording methods failed" << endl;
}
```

## Complete Resilient Bot Example

```cpp
int main() {
    // 1. Load configuration
    BotConfig config = loadConfig();
    
    // 2. Initialize Meeting SDK
    InitParam initParam;
    initParam.strWebDomain = "https://zoom.us";
    initParam.emLanguageID = LANGUAGE_English;
    initParam.enableLogByDefault = true;
    
    SDKError err = InitSDK(initParam);
    if (err != SDKERR_SUCCESS) {
        cerr << "InitSDK failed: " << err << endl;
        return 1;
    }
    
    // 3. Authenticate SDK with JWT
    AuthContext authCtx;
    authCtx.jwt_token = generateJWT(SDK_KEY, SDK_SECRET);
    
    IAuthService* authService = CreateAuthService();
    authService->SDKAuth(authCtx);
    
    // Wait for auth callback...
    
    // 4. Fetch meeting info + OBF token from REST API
    MeetingInfo meetingInfo = fetchMeetingInfoFromAPI(MEETING_ID);
    string obfToken = fetchOBFTokenFromAPI(USER_ID);
    
    if (meetingInfo.empty() || obfToken.empty()) {
        cerr << "ABORT: Failed to get meeting info or OBF token" << endl;
        CleanUPSDK();
        return 1;
    }
    
    // 5. Join meeting with retry
    MeetingBot bot(config);
    bool joined = bot.joinMeetingWithRetry(
        meetingInfo.number,
        meetingInfo.password,
        obfToken,
        "Transcription Bot"
    );
    
    if (!joined) {
        cerr << "ABORT: Failed to join meeting" << endl;
        bot.cleanup();
        CleanUPSDK();
        return 1;
    }
    
    // 6. SDK callbacks handle: StartRawRecording, subscribe, reconnection
    
    // 7. Keep running until meeting ends
    bot.runEventLoop();
    
    // 8. Cleanup
    bot.cleanup();
    CleanUPSDK();
    
    return 0;
}
```
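
The "wait for auth callback" step can be bounded by `auth_timeout_ms`. This is a minimal sketch; `AuthWaiter` is a hypothetical class, and it assumes the app's auth event handler calls `report()` from a different thread than the one calling `wait()`.

```cpp
#include <chrono>
#include <condition_variable>
#include <mutex>
#include <optional>

// Hypothetical bridge between the SDK auth callback and the startup code
class AuthWaiter {
public:
    // Call from the auth event handler with whether authentication succeeded
    void report(bool success) {
        {
            std::lock_guard<std::mutex> lock(mutex_);
            result_ = success;
        }
        cv_.notify_all();
    }

    // Returns the reported result, or std::nullopt if the timeout elapses first
    std::optional<bool> wait(int timeoutMs) {
        std::unique_lock<std::mutex> lock(mutex_);
        cv_.wait_for(lock, std::chrono::milliseconds(timeoutMs),
                     [this] { return result_.has_value(); });
        return result_;
    }

private:
    std::mutex mutex_;
    std::condition_variable cv_;
    std::optional<bool> result_;
};
```

Returning `std::optional<bool>` lets the caller log a rejected JWT (`false`) differently from a callback that never arrived (`std::nullopt`).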

## Comparison: Meeting SDK Bot vs RTMS Bot

| Aspect | Meeting SDK Bot | RTMS Bot |
|--------|----------------|----------|
| **Visibility** | Visible participant | Invisible (read-only service) |
| **Authentication** | JWT + OBF token | REST API trigger + webhook |
| **Join Dependency** | Owner must be present | No dependency on participants |
| **Retry Logic** | Required (owner presence) | Not applicable (webhook-based) |
| **Media Access** | Raw audio/video/share via SDK | Audio/video/text/share/chat via WebSocket |
| **Recording Control** | Full (local, cloud, raw) | None (read-only) |
| **Interaction** | Can send chat, reactions | Cannot interact |
| **Resource Usage** | Higher (full SDK) | Lower (WebSocket only) |
| **Use Case** | Interactive bots, recording, moderation | Passive transcription, analytics |

**Choose Meeting SDK Bot when:**
- You need to interact with the meeting (chat, reactions)
- You need local recording control
- You want to be visible in the participant list
- You're processing your own meetings

**Choose RTMS Bot when:**
- You only need to observe/transcribe
- You want minimal resource usage
- You prefer invisible operation
- You're processing external meetings

## Troubleshooting

### Bot Never Joins (OBF Owner Not Present)

**Symptom:** All join attempts fail with "owner not in meeting"

**Solution:**
1. Verify that the owner (the user the OBF token belongs to) has joined the meeting
2. Increase `join_retry_attempts` or `join_retry_interval_ms`
3. Check the meeting start time and don't attempt to join before the meeting starts
4. Consider a webhook: listen for the owner's `meeting.participant_joined` event and join after it arrives
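
The webhook option can be wired in as a gate that the join code waits on. This is a minimal sketch; `OwnerPresenceGate` is a hypothetical class, and it assumes the webhook handler can extract a participant identifier that matches the one stored for the owner.

```cpp
#include <chrono>
#include <condition_variable>
#include <mutex>
#include <string>
#include <utility>

// Hypothetical gate: opens once the OBF token owner has joined
class OwnerPresenceGate {
public:
    explicit OwnerPresenceGate(std::string ownerId) : ownerId_(std::move(ownerId)) {}

    // Call from the webhook handler for each meeting.participant_joined event
    // Assumption: participantId is comparable to the stored owner ID
    void onParticipantJoined(const std::string& participantId) {
        if (participantId != ownerId_) {
            return;  // Ignore everyone except the owner
        }
        {
            std::lock_guard<std::mutex> lock(mutex_);
            present_ = true;
        }
        cv_.notify_all();
    }

    // Returns true if the owner joined before the timeout
    bool waitForOwner(std::chrono::milliseconds timeout) {
        std::unique_lock<std::mutex> lock(mutex_);
        return cv_.wait_for(lock, timeout, [this] { return present_; });
    }

private:
    const std::string ownerId_;
    std::mutex mutex_;
    std::condition_variable cv_;
    bool present_ = false;
};
```

Keep `joinMeetingWithRetry()` after the gate: the webhook can be delayed, and the owner may leave again before the bot connects.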

### Raw Recording Permission Denied

**Symptom:** `CanStartRawRecording()` returns error

**Solution:**
1. Admin → Account Settings → Meeting → In Meeting (Advanced)
2. Enable "Allow access to raw data (audio, video, sharing) for Meeting SDK"
3. Requires "Raw Data" entitlement from Zoom support

### Frequent Disconnections During Meeting

**Symptom:** Bot reconnects multiple times, then gives up

**Solution:**
1. Increase `reconnect_max_attempts` (e.g., 5 instead of 3)
2. Increase `reconnect_base_delay_ms` if network is slow
3. Check server network stability
4. Monitor CPU/memory usage (insufficient resources can cause disconnects)

### OBF Token Expires During Meeting

**Symptom:** Reconnection fails with "invalid token"

**Solution:**
1. Fetch a fresh OBF token in `attemptRejoin()` before rejoining
2. Monitor token expiration (`expire_in` from the API response)
3. If you use a shorter `ttl`, raise it (max TTL: 7200s = 2 hours)
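
One way to back `isOBFTokenExpired()` is to record the expiry time when the token is fetched. This is a minimal sketch; `ObfTokenExpiry` is a hypothetical class, and the 60s safety margin is an assumption meant to cover the time a rejoin takes.

```cpp
#include <chrono>

// Hypothetical tracker for the OBF token lifetime
class ObfTokenExpiry {
public:
    using Clock = std::chrono::steady_clock;  // Unaffected by wall-clock changes

    // Call right after fetching a token, passing its lifetime in seconds
    void reset(int lifetimeSeconds, Clock::time_point now = Clock::now()) {
        expiresAt_ = now + std::chrono::seconds(lifetimeSeconds);
        hasToken_ = true;
    }

    // True if no token was recorded or it expires within the safety margin
    bool needsRefresh(Clock::time_point now = Clock::now()) const {
        return !hasToken_ || now + kSafetyMargin >= expiresAt_;
    }

private:
    static constexpr std::chrono::seconds kSafetyMargin{60};  // Assumed margin
    Clock::time_point expiresAt_{};
    bool hasToken_ = false;
};
```

With a 7200s token, `needsRefresh()` starts returning true 7140s after `reset()`, so a rejoin near the end of the lifetime fetches a new token first.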

## Resources

- **Meeting SDK Linux**: https://developers.zoom.us/docs/meeting-sdk/linux/
- **Raw Data Guide**: https://developers.zoom.us/docs/meeting-sdk/linux/add-features/raw-data/
- **OBF FAQ**: https://developers.zoom.us/docs/meeting-sdk/obf-faq/
- **REST API - Get Meeting**: https://developers.zoom.us/docs/api/rest/reference/zoom-api/methods/#operation/meeting
- **REST API - Get OBF Token**: https://developers.zoom.us/docs/api/rest/reference/zoom-api/methods/#operation/userToken
- **RTMS Bot Alternative**: [../../rtms/examples/rtms-bot.md](../../rtms/examples/rtms-bot.md)
