# Meeting SDK - Linux Reference

Reference for the Zoom Meeting SDK on Linux, covering dependencies, build and Docker setup, event listeners, raw data, troubleshooting, and core APIs.

## System Requirements

- **OS**: Ubuntu 22+, CentOS 8/9, Oracle Linux 8
- **Architecture**: x86_64
- **Build Tools**: cmake 3.16+, gcc/g++ with C++11 support

## Dependencies

### Ubuntu 22/23

```bash
# Build essentials
apt-get update
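apt-get install -y build-essential cmake

# Development headers required by the CMake template (GLib/GIO and zlib)
apt-get install -y libglib2.0-dev zlib1g-dev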

# X11/XCB libraries (required by SDK)
apt-get install -y --no-install-recommends --no-install-suggests \
    libx11-xcb1 \
    libxcb-xfixes0 \
    libxcb-shape0 \
    libxcb-shm0 \
    libxcb-randr0 \
    libxcb-image0 \
    libxcb-keysyms1 \
    libxcb-xtest0

# Optional but recommended
apt-get install -y --no-install-recommends --no-install-suggests \
    libdbus-1-3 \
    libglib2.0-0 \
    libgbm1 \
    libxfixes3 \
    libgl1 \
    libdrm2 \
    libgssapi-krb5-2

# For curl-based JWT fetching
apt-get install -y \
    libcurl4-openssl-dev \
    openssl \
    ca-certificates \
    pkg-config

# Audio support (PulseAudio)
apt-get install -y \
    libasound2 \
    libasound2-plugins \
    alsa \
    alsa-utils \
    alsa-oss \
    pulseaudio \
    pulseaudio-utils

# Optional: FFmpeg for video processing
apt-get install -y libavformat-dev libavfilter-dev libavdevice-dev ffmpeg

# If SDL2 errors occur
apt-get install -y libegl-mesa0 libsdl2-dev g++-multilib
```

### CentOS 8/9

```bash
# Build essentials
sudo yum install cmake gcc gcc-c++

# Enable required repos (CentOS 9)
sudo dnf config-manager --set-enabled crb
sudo dnf install epel-release epel-next-release

# XCB libraries
sudo yum install \
    libxcb-devel \
    xcb-util-devel \
    xcb-util-image \
    xcb-util-keysyms

# OpenGL/Mesa (for runtime)
sudo yum install \
    mesa-libGL \
    mesa-libGL-devel \
    mesa-dri-drivers

# Curl support
sudo yum install -y openssl-devel libcurl-devel

# PulseAudio
sudo yum install -y pulseaudio pulseaudio-utils

# Optional: FFmpeg
sudo yum install -y libavformat-dev libavfilter-dev libavdevice-dev ffmpeg

# If SDL2 errors occur
sudo yum install -y SDL2-devel
```

## CMakeLists.txt Template

```cmake
cmake_minimum_required(VERSION 3.16)

project(meetingSDKDemo CXX)
set(CMAKE_CXX_FLAGS "${CMAKE_CXX_FLAGS} -std=c++11 -g -O0")
add_definitions(-std=c++11)
set(CMAKE_BUILD_TYPE Debug)
set(CMAKE_EXPORT_COMPILE_COMMANDS ON)

set(CMAKE_ARCHIVE_OUTPUT_DIRECTORY ${CMAKE_SOURCE_DIR}/lib)
set(CMAKE_LIBRARY_OUTPUT_DIRECTORY ${CMAKE_SOURCE_DIR}/lib)
set(CMAKE_RUNTIME_OUTPUT_DIRECTORY ${CMAKE_SOURCE_DIR}/bin)

find_package(PkgConfig REQUIRED)
find_package(ZLIB REQUIRED)

# GLib (required for main loop)
pkg_check_modules(GLIB REQUIRED glib-2.0)
pkg_check_modules(GIO REQUIRED gio-2.0)

# Include directories
include_directories(${CMAKE_SOURCE_DIR}/include)
include_directories(${CMAKE_SOURCE_DIR}/include/h)
include_directories(${GLIB_INCLUDE_DIRS} ${GIO_INCLUDE_DIRS})

# Common GLib paths
include_directories(/usr/include/glib-2.0/)
include_directories(/usr/include/glib-2.0/glib)
include_directories(/usr/lib/x86_64-linux-gnu/glib-2.0/include/)
include_directories(/usr/lib64/glib-2.0/include/)

# Link directories
link_directories(${GLIB_LIBRARY_DIRS} ${GIO_LIBRARY_DIRS})
link_directories(${CMAKE_SOURCE_DIR}/lib/zoom_meeting_sdk)
link_directories(${CMAKE_SOURCE_DIR}/lib/zoom_meeting_sdk/qt_libs)
link_directories(${CMAKE_SOURCE_DIR}/lib/zoom_meeting_sdk/qt_libs/Qt/lib)

add_definitions(${GLIB_CFLAGS_OTHER} ${GIO_CFLAGS_OTHER})

# Source files
add_executable(meetingSDKDemo 
    ${CMAKE_SOURCE_DIR}/meeting_sdk_demo.cpp
    ${CMAKE_SOURCE_DIR}/AuthServiceEventListener.cpp
    ${CMAKE_SOURCE_DIR}/MeetingServiceEventListener.cpp
    ${CMAKE_SOURCE_DIR}/MeetingReminderEventListener.cpp
    ${CMAKE_SOURCE_DIR}/MeetingParticipantsCtrlEventListener.cpp
    ${CMAKE_SOURCE_DIR}/MeetingRecordingCtrlEventListener.cpp
    # Raw data handlers (if needed)
    ${CMAKE_SOURCE_DIR}/ZoomSDKRenderer.cpp
    ${CMAKE_SOURCE_DIR}/ZoomSDKAudioRawData.cpp
    ${CMAKE_SOURCE_DIR}/ZoomSDKVideoSource.cpp
    ${CMAKE_SOURCE_DIR}/ZoomSDKVirtualAudioMicEvent.cpp
)

# Link libraries
target_link_libraries(meetingSDKDemo ${GLIB_LIBRARIES} ${GIO_LIBRARIES})
target_link_libraries(meetingSDKDemo gcc_s gcc)
target_link_libraries(meetingSDKDemo meetingsdk)
target_link_libraries(meetingSDKDemo glib-2.0)
target_link_libraries(meetingSDKDemo curl)
target_link_libraries(meetingSDKDemo pthread)

# Create symlink for SDK
execute_process(COMMAND ln -sf libmeetingsdk.so libmeetingsdk.so.1
    WORKING_DIRECTORY ${CMAKE_SOURCE_DIR}/lib/zoom_meeting_sdk
)

# Copy config to bin
configure_file(${CMAKE_SOURCE_DIR}/config.txt ${CMAKE_SOURCE_DIR}/bin/config.txt COPYONLY)

# Copy SDK files to bin
file(COPY ${CMAKE_SOURCE_DIR}/lib/zoom_meeting_sdk/ DESTINATION ${CMAKE_SOURCE_DIR}/bin)
```

## Configuration File

### config.txt Format

```
meeting_number: "1234567890"
token: "eyJhbGciOiJIUzI1NiIsInR5cCI6IkpXVCJ9..."
meeting_password: "abc123"
recording_token: ""
onBehalfOf_Token: ""
GetVideoRawData: "true"
GetAudioRawData: "true"
SendVideoRawData: "false"
SendAudioRawData: "false"
```
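A minimal sketch of a parser for this format, assuming one `key: "value"` pair per line with no escaped quotes. `ParseConfig`, `ConfigFlag`, and `ConfigExample` are hypothetical helpers, not SDK functions.

```cpp
#include <cassert>
#include <cstddef>
#include <map>
#include <sstream>
#include <string>

using Config = std::map<std::string, std::string>;

// Hypothetical helper: parses lines of the form  key: "value"
// Assumption: values contain no escaped quotes.
Config ParseConfig(const std::string& text) {
    Config config;
    std::istringstream in(text);
    std::string line;
    while (std::getline(in, line)) {
        // Split on the first colon so values such as URLs stay intact
        const std::size_t colon = line.find(':');
        if (colon == std::string::npos) continue;

        const std::size_t open = line.find('"', colon);
        const std::size_t close = line.rfind('"');
        if (open == std::string::npos || close == open) continue;  // Skip malformed lines

        config[line.substr(0, colon)] = line.substr(open + 1, close - open - 1);
    }
    return config;
}

// Hypothetical helper: flags are stored as strings; a missing key counts as false
bool ConfigFlag(const Config& config, const std::string& key) {
    const auto it = config.find(key);
    return it != config.end() && it->second == "true";
}

// Hypothetical usage
void ConfigExample() {
    const Config cfg =
        ParseConfig("meeting_number: \"1234567890\"\nGetVideoRawData: \"true\"\n");
    assert(cfg.at("meeting_number") == "1234567890");
    assert(ConfigFlag(cfg, "GetVideoRawData"));
}
```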

### config.json Format (Alternative)

```json
{
  "meeting_number": "1234567890",
  "token": "YOUR_JWT_TOKEN",
  "meeting_password": "abc123",
  "recording_token": "",
  "remote_url": "https://your-auth-endpoint.com",
  "useJWTTokenFromWebService": "false",
  "useRecordingTokenFromWebService": "false"
}
```

## Docker Setup

### Dockerfile (Ubuntu)

```dockerfile
FROM ubuntu:22.04

# Prevent interactive prompts
ENV DEBIAN_FRONTEND=noninteractive

# Install dependencies
RUN apt-get update && apt-get install -y \
    build-essential cmake \
    libx11-xcb1 libxcb-xfixes0 libxcb-shape0 libxcb-shm0 \
    libxcb-randr0 libxcb-image0 libxcb-keysyms1 libxcb-xtest0 \
    libdbus-1-3 libglib2.0-0 libgbm1 libxfixes3 libgl1 libdrm2 \
    libglib2.0-dev zlib1g-dev \
    libcurl4-openssl-dev openssl ca-certificates pkg-config \
    pulseaudio pulseaudio-utils \
    && rm -rf /var/lib/apt/lists/*

WORKDIR /app

# Copy project files
COPY . .

# Build
RUN cd demo && cmake -B build && cd build && make

# Setup audio config
RUN mkdir -p ~/.config && \
    echo "[General]" > ~/.config/zoomus.conf && \
    echo "system.audio.type=default" >> ~/.config/zoomus.conf

CMD ["./demo/bin/meetingSDKDemo"]
```

### PulseAudio Setup (Headless)

Create `setup-pulseaudio.sh`:

```bash
#!/bin/bash

# Start PulseAudio daemon
pulseaudio --start --exit-idle-time=-1

# Create virtual speaker
pactl load-module module-null-sink sink_name=virtual_speaker sink_properties=device.description="Virtual_Speaker"

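# Create virtual microphone (a null sink; its monitor acts as the input source)
pactl load-module module-null-sink sink_name=virtual_mic sink_properties=device.description="Virtual_Microphone"

# Use the virtual devices by default
pactl set-default-sink virtual_speaker
pactl set-default-source virtual_mic.monitor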

# Create zoomus.conf
mkdir -p ~/.config
cat > ~/.config/zoomus.conf << EOF
[General]
system.audio.type=default
EOF

echo "PulseAudio configured for headless operation"
```

### Docker Compose

```yaml
version: '3.8'
services:
  meeting-bot:
    build: .
    environment:
      # Uses the host's PulseAudio socket; replace 1000 (here and in volumes) with the host user's UID
      - PULSE_SERVER=unix:/run/user/1000/pulse/native
    volumes:
      - ./config.txt:/app/demo/bin/config.txt
      - /run/user/1000/pulse:/run/user/1000/pulse
    network_mode: host
```

## Event Listeners

### AuthServiceEventListener

```cpp
// AuthServiceEventListener.h
#pragma once
#include "auth_service_interface.h"

USING_ZOOM_SDK_NAMESPACE  // Assumed macro name; confirm in your SDK headers

class AuthServiceEventListener : public IAuthServiceEvent {
public:
    AuthServiceEventListener(void (*onComplete)()) 
        : onAuthComplete(onComplete) {}
    
    void onAuthenticationReturn(AuthResult ret) override {
        if (ret == AUTHRET_SUCCESS && onAuthComplete) {
            onAuthComplete();
        }
    }
    
    void onLoginReturnWithReason(LOGINSTATUS ret, IAccountInfo* info, LoginFailReason reason) override {}
    void onLogout() override {}
    void onZoomIdentityExpired() override {}
    void onZoomAuthIdentityExpired() override {}

private:
    void (*onAuthComplete)();
};
```

### MeetingServiceEventListener

```cpp
// MeetingServiceEventListener.h
#pragma once
#include "meeting_service_interface.h"

USING_ZOOM_SDK_NAMESPACE  // Assumed macro name; confirm in your SDK headers

class MeetingServiceEventListener : public IMeetingServiceEvent {
public:
    MeetingServiceEventListener(
        void (*onJoined)(),
        void (*onEnded)(), 
        void (*onInMeeting)()
    ) : onMeetingJoined(onJoined), 
        onMeetingEnded(onEnded),
        onInMeetingCallback(onInMeeting) {}
    
    void onMeetingStatusChanged(MeetingStatus status, int iResult) override {
        if (status == MEETING_STATUS_CONNECTING) {
            // Still connecting: do in-meeting work in onInMeetingCallback instead
            if (onMeetingJoined) onMeetingJoined();
        }
        else if (status == MEETING_STATUS_INMEETING) {
            if (onInMeetingCallback) onInMeetingCallback();
        }
        else if (status == MEETING_STATUS_ENDED) {
            if (onMeetingEnded) onMeetingEnded();
        }
    }
    
    void onMeetingStatisticsWarningNotification(StatisticsWarningType type) override {}
    void onMeetingParameterNotification(const MeetingParameter* param) override {}
    void onSuspendParticipantsActivities() override {}
    void onAICompanionActiveChangeNotice(bool isActive) override {}

private:
    void (*onMeetingJoined)();
    void (*onMeetingEnded)();
    void (*onInMeetingCallback)();
};
```

### MeetingParticipantsCtrlEventListener

```cpp
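// MeetingParticipantsCtrlEventListener.h
#pragma once
// Include the audio header first (see Include Order Issues)
#include "meeting_service_components/meeting_audio_interface.h"
#include "meeting_service_components/meeting_participants_ctrl_interface.h"

USING_ZOOM_SDK_NAMESPACE  // Assumed macro name; confirm in your SDK headers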

class MeetingParticipantsCtrlEventListener : public IMeetingParticipantsCtrlEvent {
public:
    MeetingParticipantsCtrlEventListener(
        void (*onHost)(),
        void (*onCoHost)()
    ) : onIsHost(onHost), onIsCoHost(onCoHost) {}
    
    void onUserJoin(IList<unsigned int>* lstUserID, const zchar_t* strUserList) override {}
    void onUserLeft(IList<unsigned int>* lstUserID, const zchar_t* strUserList) override {}
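    // userId is not checked here, so the callbacks must verify the role change applies to this client
    void onHostChangeNotification(unsigned int userId) override {
        if (onIsHost) onIsHost();
    }
    void onCoHostChangeNotification(unsigned int userId, bool isCoHost) override {
        if (isCoHost && onIsCoHost) onIsCoHost();
    }
    void onLowOrRaiseHandStatusChanged(bool bLow, unsigned int userid) override {}
    // Override any remaining pure virtual methods declared in your SDK version's header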

private:
    void (*onIsHost)();
    void (*onIsCoHost)();
};
```
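The listener above ignores `userId`. Assuming these notifications fire for any participant's role change and `userId` identifies the affected participant, one way to react only to the bot's own promotion is sketched here. `SelfRoleFilter` is a hypothetical class; obtain the bot's own user ID from the participants controller as described in your SDK headers.

```cpp
#include <cassert>
#include <functional>
#include <utility>

// Hypothetical helper: forwards role changes only when they promote this client.
// Assumption: userId identifies the participant whose role changed.
class SelfRoleFilter {
public:
    SelfRoleFilter(unsigned int selfId, std::function<void()> onPromoted)
        : selfId_(selfId), onPromoted_(std::move(onPromoted)) {
        assert(onPromoted_ != nullptr);
    }

    // Call from onHostChangeNotification
    void OnHostChange(unsigned int userId) {
        if (userId == selfId_) onPromoted_();
    }

    // Call from onCoHostChangeNotification; losing co-host is ignored
    void OnCoHostChange(unsigned int userId, bool isCoHost) {
        if (isCoHost && userId == selfId_) onPromoted_();
    }

private:
    unsigned int selfId_;
    std::function<void()> onPromoted_;
};
```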

## Raw Data Requirements

### Recording Permission

Raw data access requires one of:
1. **Host** status
2. **Co-host** status
3. **Recording permission** from host
4. **Recording token** (`app_privilege_token`)

```cpp
// Check and start raw recording
void CheckAndStartRawRecording() {
    IMeetingRecordingController* recordCtrl = 
        m_pMeetingService->GetMeetingRecordingController();
    
    SDKError canStart = recordCtrl->CanStartRawRecording();
    
    if (canStart == SDKERR_SUCCESS) {
        recordCtrl->StartRawRecording();
        // Now subscribe to raw data
    } else {
        std::cout << "Need host/cohost/recording permission" << std::endl;
    }
}
```
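Because permission can arrive through several events (host, co-host, or a recording grant), the check may run more than once. A minimal sketch of a start-once guard, assuming all callbacks arrive on one thread. `RawRecordingStarter` is hypothetical; its two callables would wrap `CanStartRawRecording()` and `StartRawRecording()`, each compared against `SDKERR_SUCCESS`.

```cpp
#include <cassert>
#include <functional>
#include <utility>

// Hypothetical helper: starts raw recording at most once.
// Assumption: TryStart is only called from a single thread.
class RawRecordingStarter {
public:
    RawRecordingStarter(std::function<bool()> canStart, std::function<bool()> start)
        : canStart_(std::move(canStart)), start_(std::move(start)) {
        assert(canStart_ != nullptr && start_ != nullptr);
    }

    // Returns true once recording has started; safe to call from every permission event
    bool TryStart() {
        if (started_) return true;       // Already running, nothing to do
        if (!canStart_()) return false;  // No permission yet
        started_ = start_();             // A failed start can be retried later
        return started_;
    }

private:
    std::function<bool()> canStart_;
    std::function<bool()> start_;
    bool started_ = false;
};
```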

### Video Resolutions

```cpp
// Choose one resolution per renderer
videoHelper->setRawDataResolution(ZoomSDKResolution_90P);
videoHelper->setRawDataResolution(ZoomSDKResolution_180P);
videoHelper->setRawDataResolution(ZoomSDKResolution_360P);
videoHelper->setRawDataResolution(ZoomSDKResolution_720P);
videoHelper->setRawDataResolution(ZoomSDKResolution_1080P);
```

### Audio Format

- **Format**: PCM (raw)
- **Sample Rate**: 32000 Hz
- **Channels**: Mono or Stereo
- **Bit Depth**: 16-bit
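These parameters determine the data rate, which is useful for sizing buffers. A small sketch, assuming 16-bit samples with no padding; both function names are hypothetical.

```cpp
#include <cassert>
#include <cstdint>

// Hypothetical helper: 16-bit PCM uses 2 bytes per sample per channel
std::uint32_t PcmBytesPerSecond(std::uint32_t sampleRate, std::uint32_t channels) {
    return sampleRate * channels * 2;
}

// Hypothetical helper: playback duration of a buffer or file of the given size
double PcmDurationSeconds(std::uint64_t bytes, std::uint32_t sampleRate,
                          std::uint32_t channels) {
    assert(sampleRate > 0 && channels > 0);
    return static_cast<double>(bytes) / PcmBytesPerSecond(sampleRate, channels);
}
```

At 32000 Hz, mono audio produces 64,000 bytes per second and stereo produces 128,000.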

## Compilation Tips

> **Note**: Specific methods/types may vary by SDK version. Always check SDK headers.

### Event Listener Interfaces

SDK event listener interfaces declare many pure virtual methods. **Implement ALL of them** (empty bodies are fine); otherwise the compiler reports "invalid new-expression of abstract class type". Check the SDK header for the complete interface definition.
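A minimal sketch of the problem, using a hypothetical `IExampleEvent` interface in place of an SDK one. A `static_assert` on `std::is_abstract` can surface a missing method next to the class definition rather than at the `new` expression.

```cpp
#include <type_traits>

// Hypothetical stand-in for an SDK event interface
class IExampleEvent {
public:
    virtual ~IExampleEvent() {}
    virtual void onFirst() = 0;
    virtual void onSecond(int code) = 0;
};

// Missing onSecond, so the class stays abstract and cannot be instantiated
class PartialListener : public IExampleEvent {
public:
    void onFirst() override {}
};

// Every pure virtual method is overridden, even with an empty body
class CompleteListener : public IExampleEvent {
public:
    void onFirst() override {}
    void onSecond(int /*code*/) override {}
};

static_assert(std::is_abstract<PartialListener>::value,
              "PartialListener is expected to be abstract");
static_assert(!std::is_abstract<CompleteListener>::value,
              "CompleteListener is missing an override");
```

Marking each method `override` also turns a signature mismatch after an SDK upgrade into a compile error.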

### Include Order Issues

Some SDK headers don't include their dependencies. If you get undefined type errors:
- Add standard includes (`<ctime>`, `<cstdint>`) before SDK headers
- Include related SDK headers in dependency order (e.g., `meeting_audio_interface.h` before `meeting_participants_ctrl_interface.h`)

### Method Signatures

Reference samples may use outdated method names. The SDK header files are the authoritative source, so always verify method signatures there.

## Troubleshooting

### Segmentation Fault on AuthSDK

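**Cause**: OpenSSL version incompatibility (the SDK needs 1.1.x, while Ubuntu 22.04 ships 3.x)

**Fix** (Ubuntu; if the URL returns 404, the revision was superseded, so pick the current `libssl1.1` package from the same directory):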
```bash
cd /tmp
wget http://security.ubuntu.com/ubuntu/pool/main/o/openssl/libssl1.1_1.1.1f-1ubuntu2.20_amd64.deb
sudo dpkg -i libssl1.1_1.1.1f-1ubuntu2.20_amd64.deb
```

### libGL Error (Mesa)

```
libGL error: MESA-LOADER: failed to open swrast
```

**Fix**:
```bash
# Ubuntu
apt-get install mesa-libGL mesa-dri-drivers

# CentOS
yum install mesa-libGL mesa-libGL-devel mesa-dri-drivers
```

### XCB Libraries Missing

```
libxcb-image.so.0 not found
libxcb-keysyms.so.1 not found
```

**Fix**:
```bash
# Ubuntu
apt-get install libxcb-image0 libxcb-keysyms1

# CentOS
yum install xcb-util-image xcb-util-keysyms
```

### No Audio in Docker

**Fix**: Create zoomus.conf before running:
```bash
mkdir -p ~/.config
echo -e "[General]\nsystem.audio.type=default" > ~/.config/zoomus.conf
```

### Cannot Start Raw Recording

**Cause**: No recording permission

**Fix**: Either:
1. Wait for host to grant recording permission
2. Use `recording_token` in config (get from [Recording Token API](https://developers.zoom.us/docs/meeting-sdk/apis/#operation/meetingLocalRecordingJoinToken))
3. Join as host using `onBehalfOf_Token`

## Cleanup

```cpp
void CleanSDK() {
    if (videoHelper) videoHelper->unSubscribe();
    if (audioHelper) audioHelper->unSubscribe();
    
    if (m_pAuthService) {
        DestroyAuthService(m_pAuthService);
        m_pAuthService = NULL;
    }
    if (m_pSettingService) {
        DestroySettingService(m_pSettingService);
        m_pSettingService = NULL;
    }
    if (m_pMeetingService) {
        DestroyMeetingService(m_pMeetingService);
        m_pMeetingService = NULL;
    }
    
    CleanUPSDK();
}
```
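`CleanSDK` unsubscribes first, destroys services next, and calls `CleanUPSDK()` last. One way to keep that ordering without a central function is a last-in, first-out cleanup stack, sketched here. `CleanupStack` is a hypothetical class, and it assumes the registered actions do not throw.

```cpp
#include <cassert>
#include <functional>
#include <utility>
#include <vector>

// Hypothetical helper: runs cleanup actions in reverse order of registration.
// Assumption: actions do not throw (they may run from the destructor).
class CleanupStack {
public:
    CleanupStack() = default;
    CleanupStack(const CleanupStack&) = delete;
    CleanupStack& operator=(const CleanupStack&) = delete;
    ~CleanupStack() { Run(); }

    void Push(std::function<void()> action) {
        assert(action != nullptr);
        actions_.push_back(std::move(action));
    }

    // Each action is removed before it runs, so it executes exactly once
    void Run() {
        while (!actions_.empty()) {
            std::function<void()> action = std::move(actions_.back());
            actions_.pop_back();
            action();
        }
    }

private:
    std::vector<std::function<void()>> actions_;
};
```

Push `CleanUPSDK()` right after initialization, each `Destroy*Service()` call after the service is created, and each `unSubscribe()` after subscribing. Only resources that were actually acquired get released.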

## API Reference

### InitParam Structure

```cpp
struct tagInitParam {
    const zchar_t* strWebDomain;        // "https://zoom.us"
    const zchar_t* strBrandingName;     // Custom branding name
    const zchar_t* strSupportUrl;       // Support URL
    SDK_LANGUAGE_ID emLanguageID;       // LANGUAGE_English, etc.
    bool enableGenerateDump;            // Enable crash dump
    bool enableLogByDefault;            // Enable logging
    unsigned int uiLogFileSize;         // Log file size (MB, default: 5)
    RawDataOptions rawdataOpts;         // Raw data options
    ConfigurableOptions obConfigOpts;   // Config options
    int wrapperType;                    // SDK wrapper type
};
```

### IAuthService Methods

| Method | Description | Returns |
|--------|-------------|---------|
| `SetEvent(IAuthServiceEvent*)` | Set auth callback | `SDKError` |
| `SDKAuth(AuthContext&)` | Authenticate with JWT | `SDKError` |
| `GetAuthResult()` | Get auth status | `AuthResult` |
| `GetSDKIdentity()` | Get SDK identity | `const zchar_t*` |
| `LogOut()` | Logout | `SDKError` |
| `GetAccountInfo()` | Get account info | `IAccountInfo*` |
| `GetLoginStatus()` | Get login status | `LOGINSTATUS` |

### IMeetingService Methods

| Method | Description | Returns |
|--------|-------------|---------|
| `SetEvent(IMeetingServiceEvent*)` | Set meeting callback | `SDKError` |
| `Join(JoinParam&)` | Join meeting | `SDKError` |
| `Start(StartParam&)` | Start meeting | `SDKError` |
| `Leave(LeaveMeetingCmd)` | Leave meeting | `SDKError` |
| `GetMeetingStatus()` | Get status | `MeetingStatus` |
| `GetMeetingInfo()` | Get meeting info | `IMeetingInfo*` |
| `GetMeetingVideoController()` | Video control | `IMeetingVideoController*` |
| `GetMeetingAudioController()` | Audio control | `IMeetingAudioController*` |
| `GetMeetingRecordingController()` | Recording control | `IMeetingRecordingController*` |
| `GetMeetingParticipantsController()` | Participants | `IMeetingParticipantsController*` |
| `GetMeetingChatController()` | Chat control | `IMeetingChatController*` |

### JoinParam4WithoutLogin Structure

```cpp
struct JoinParam4WithoutLogin {
    UINT64 meetingNumber;               // Meeting number
    const zchar_t* userName;            // Display name
    const zchar_t* psw;                 // Meeting password
    const zchar_t* vanityID;            // Personal link name
    const zchar_t* customer_key;        // Customer key
    const zchar_t* webinarToken;        // Webinar token
    const zchar_t* userZAK;             // Zoom Access Key
    const zchar_t* app_privilege_token; // App privilege token (for raw data)
    const zchar_t* onBehalfToken;       // On behalf token
    bool isVideoOff;                    // Start with video off
    bool isAudioOff;                    // Start with audio off
};
```
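The string fields are raw pointers, so the strings they point to must outlive the `Join()` call. A minimal sketch of filling them from config values, assuming `zchar_t` is `char` on Linux and that unused tokens may be left null. `JoinParamSketch` (a subset of the structure above), `BotSettings`, `OrNull`, and `BuildJoinParam` are hypothetical.

```cpp
#include <cassert>
#include <cstdint>
#include <string>

// Hypothetical subset of JoinParam4WithoutLogin (assumes zchar_t is char)
struct JoinParamSketch {
    std::uint64_t meetingNumber;
    const char* userName;
    const char* psw;
    const char* app_privilege_token;
    const char* onBehalfToken;
    bool isVideoOff;
    bool isAudioOff;
};

// Hypothetical owner of the strings; keep it alive until Join() returns
struct BotSettings {
    std::string meetingNumber;
    std::string displayName;
    std::string password;
    std::string recordingToken;
    std::string onBehalfToken;
};

// Assumption: an unused token is passed as nullptr rather than ""
const char* OrNull(const std::string& value) {
    return value.empty() ? nullptr : value.c_str();
}

JoinParamSketch BuildJoinParam(const BotSettings& settings) {
    assert(!settings.meetingNumber.empty());
    JoinParamSketch param = {};  // Zero-initialize every field
    param.meetingNumber = std::stoull(settings.meetingNumber);
    param.userName = settings.displayName.c_str();
    param.psw = settings.password.c_str();
    param.app_privilege_token = OrNull(settings.recordingToken);
    param.onBehalfToken = OrNull(settings.onBehalfToken);
    param.isVideoOff = true;   // Example choice: join without sending video
    param.isAudioOff = false;
    return param;
}
```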

### IZoomSDKRenderer Methods

| Method | Description | Returns |
|--------|-------------|---------|
| `setRawDataResolution(ZoomSDKResolution)` | Set resolution | `SDKError` |
| `subscribe(uint32_t userId, ZoomSDKRawDataType)` | Subscribe to video | `SDKError` |
| `unSubscribe()` | Unsubscribe | `SDKError` |
| `getResolution()` | Get resolution | `ZoomSDKResolution` |
| `getSubscribeId()` | Get user ID | `uint32_t` |

**ZoomSDKResolution values:** `ZoomSDKResolution_90P`, `_180P`, `_360P`, `_720P`, `_1080P`

### YUVRawDataI420 Methods

| Method | Description | Returns |
|--------|-------------|---------|
| `GetStreamWidth()` | Video width | `uint32_t` |
| `GetStreamHeight()` | Video height | `uint32_t` |
| `GetYBuffer()` | Y plane buffer | `char*` |
| `GetUBuffer()` | U plane buffer | `char*` |
| `GetVBuffer()` | V plane buffer | `char*` |
| `GetBufferLen()` | Total buffer length | `uint32_t` |
| `GetRotation()` | Rotation angle | `int` |
| `GetAlphaBuffer()` | Alpha channel | `char*` |

**Video Format:**
- YUV420 (I420) contiguous planar format (no strides)
- Y plane: `width * height` bytes
- U plane: `(width/2) * (height/2)` bytes
- V plane: `(width/2) * (height/2)` bytes
- Total size: `width * height * 1.5` bytes
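The plane sizes above can be applied as in this sketch, which copies one frame into a single buffer in Y, U, V order. It assumes even width and height and no strides; `PackI420Frame` is a hypothetical helper whose arguments would come from `GetYBuffer()`, `GetUBuffer()`, `GetVBuffer()`, `GetStreamWidth()`, and `GetStreamHeight()`.

```cpp
#include <cassert>
#include <cstddef>
#include <vector>

// Hypothetical helper: copies the three planes into one contiguous I420 frame.
// Assumption: even dimensions, rows packed with no stride padding.
std::vector<char> PackI420Frame(const char* y, const char* u, const char* v,
                                std::size_t width, std::size_t height) {
    assert(width % 2 == 0 && height % 2 == 0);
    const std::size_t ySize = width * height;
    const std::size_t uvSize = (width / 2) * (height / 2);  // Size of U and of V

    std::vector<char> frame;
    frame.reserve(ySize + 2 * uvSize);
    frame.insert(frame.end(), y, y + ySize);
    frame.insert(frame.end(), u, u + uvSize);
    frame.insert(frame.end(), v, v + uvSize);
    return frame;
}
```

For 640x360, the Y plane is 230,400 bytes, U and V are 57,600 bytes each, and the frame totals 345,600 bytes.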

### AudioRawData Methods

| Method | Description | Returns |
|--------|-------------|---------|
| `GetBuffer()` | Audio buffer | `char*` |
| `GetBufferLen()` | Buffer length (bytes) | `uint32_t` |
| `GetSampleRate()` | Sample rate (Hz) | `uint32_t` |
| `GetChannelNum()` | Number of channels | `uint32_t` |

**Audio Format:**
- PCM (uncompressed), 16-bit, little-endian
- Sample rate: 32000 Hz (typical)
- Channels: 1 (mono) or 2 (stereo)
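Since the samples are already 16-bit little-endian PCM, prepending a standard 44-byte RIFF/WAVE header makes them playable without conversion. A minimal sketch, assuming less than 4 GB of audio; the helper names are hypothetical, and the rate and channel count would come from `GetSampleRate()` and `GetChannelNum()`.

```cpp
#include <cassert>
#include <cstdint>
#include <vector>

// Hypothetical helper: appends the low `bytes` bytes of value, least significant first
void AppendLE(std::vector<std::uint8_t>& out, std::uint32_t value, int bytes) {
    for (int i = 0; i < bytes; ++i) {
        out.push_back(static_cast<std::uint8_t>((value >> (8 * i)) & 0xFF));
    }
}

// Hypothetical helper: appends a four-character chunk tag
void AppendTag(std::vector<std::uint8_t>& out, const char* tag) {
    out.insert(out.end(), tag, tag + 4);
}

// Hypothetical helper: builds a WAV header for 16-bit PCM.
// Assumption: 36 + dataBytes fits in 32 bits.
std::vector<std::uint8_t> MakeWavHeader(std::uint32_t dataBytes, std::uint32_t sampleRate,
                                        std::uint32_t channels) {
    const std::uint32_t blockAlign = channels * 2;  // Bytes per sample frame
    std::vector<std::uint8_t> header;
    AppendTag(header, "RIFF");
    AppendLE(header, 36 + dataBytes, 4);            // File size minus 8 bytes
    AppendTag(header, "WAVE");
    AppendTag(header, "fmt ");
    AppendLE(header, 16, 4);                        // fmt chunk size
    AppendLE(header, 1, 2);                         // Format 1 = integer PCM
    AppendLE(header, channels, 2);
    AppendLE(header, sampleRate, 4);
    AppendLE(header, sampleRate * blockAlign, 4);   // Byte rate
    AppendLE(header, blockAlign, 2);
    AppendLE(header, 16, 2);                        // Bits per sample
    AppendTag(header, "data");
    AppendLE(header, dataBytes, 4);
    assert(header.size() == 44);
    return header;
}
```

When streaming to disk, write a placeholder header first and overwrite it once the final byte count is known.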

### Playing Raw Files with FFmpeg

Raw files have no headers, so specify the format explicitly:

```bash
# Play YUV video (adjust dimensions to match your output)
ffplay -video_size 640x360 -pixel_format yuv420p -f rawvideo video.yuv

# Convert YUV to MP4
ffmpeg -video_size 640x360 -pixel_format yuv420p -f rawvideo -i video.yuv -c:v libx264 output.mp4

# Play PCM audio (if ffplay rejects -ac, use -ch_layout mono instead)
ffplay -f s16le -ar 32000 -ac 1 audio.pcm

# Convert PCM to WAV
ffmpeg -f s16le -ar 32000 -ac 1 -i audio.pcm output.wav

# Combine video + audio into MP4
# (raw video defaults to 25 fps; add -framerate before -i video.yuv to match the capture rate)
ffmpeg -video_size 640x360 -pixel_format yuv420p -f rawvideo -i video.yuv \
       -f s16le -ar 32000 -ac 1 -i audio.pcm \
       -c:v libx264 -c:a aac -shortest output.mp4
```
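A raw video file stores no timing, so the frame rate has to be supplied through FFmpeg's `-framerate` input option. One way to estimate it is from the two file sizes, as sketched here. This assumes both captures cover the same time span, the resolution never changed, and audio is 16-bit; `EstimateFrameRate` is a hypothetical helper.

```cpp
#include <cassert>
#include <cstdint>

// Hypothetical helper: average frames per second, using the audio as the clock.
// Assumptions: same time span, constant resolution, 16-bit PCM audio.
double EstimateFrameRate(std::uint64_t videoBytes, std::uint64_t width, std::uint64_t height,
                         std::uint64_t audioBytes, std::uint64_t sampleRate,
                         std::uint64_t channels) {
    assert(width > 0 && height > 0);
    assert(audioBytes > 0 && sampleRate > 0 && channels > 0);

    const std::uint64_t frameBytes = width * height * 3 / 2;  // One I420 frame
    const std::uint64_t frames = videoBytes / frameBytes;     // Whole frames only
    const double seconds =
        static_cast<double>(audioBytes) / static_cast<double>(sampleRate * channels * 2);
    return static_cast<double>(frames) / seconds;
}
```

For example, 51,840,000 bytes of 640x360 video (150 frames) against 640,000 bytes of 32000 Hz mono audio (10 seconds) gives 15 fps. The result is an average, so variable frame rates can still drift locally.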

### Error Codes (SDKError)

| Code | Description |
|------|-------------|
| `SDKERR_SUCCESS` | Success |
| `SDKERR_INVALID_PARAMETER` | Invalid parameter |
| `SDKERR_UNINITIALIZE` | SDK not initialized |
| `SDKERR_UNAUTHENTICATION` | Not authenticated |
| `SDKERR_NO_PERMISSION` | No permission |
| `SDKERR_NO_AUDIODEVICE_ISFOUND` | No audio device |
| `SDKERR_NO_VIDEODEVICE_ISFOUND` | No video device |
| `SDKERR_INTERNAL_ERROR` | Internal error |
| `SDKERR_SERVICE_FAILED` | Service failed |
| `SDKERR_MEMORY_FAILED` | Memory allocation failed |
| `SDKERR_TOO_FREQUENT_CALL` | API called too frequently |
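Assuming `SDKERR_TOO_FREQUENT_CALL` clears after a short wait, a caller could retry it with exponential backoff and return every other code immediately. In this sketch, `CallResult` is a hypothetical stand-in for `SDKError` and `RetryIfThrottled` is a hypothetical helper.

```cpp
#include <cassert>
#include <chrono>
#include <functional>
#include <thread>

// Hypothetical stand-in for a subset of SDKError
enum class CallResult { Success, NoPermission, TooFrequentCall };

// Hypothetical helper: retries only throttled calls, doubling the delay each time.
// Assumption: throttling is transient.
CallResult RetryIfThrottled(const std::function<CallResult()>& call, int maxAttempts,
                            std::chrono::milliseconds delay) {
    assert(maxAttempts > 0);
    CallResult result = call();
    for (int attempt = 1;
         attempt < maxAttempts && result == CallResult::TooFrequentCall; ++attempt) {
        std::this_thread::sleep_for(delay);
        delay *= 2;
        result = call();
    }
    return result;
}
```

Sleeping blocks the calling thread. On the thread that runs the GLib main loop, a timer-based retry is likely the safer choice.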

### Authentication Results (AuthResult)

| Result | Description |
|--------|-------------|
| `AUTHRET_SUCCESS` | Authentication successful |
| `AUTHRET_KEYORSECRETEMPTY` | Key or secret empty |
| `AUTHRET_JWTTOKENWRONG` | JWT token invalid |
| `AUTHRET_OVERTIME` | Operation timed out |

### Meeting Status (MeetingStatus)

| Status | Description |
|--------|-------------|
| `MEETING_STATUS_IDLE` | No meeting |
| `MEETING_STATUS_CONNECTING` | Connecting |
| `MEETING_STATUS_INMEETING` | In meeting |
| `MEETING_STATUS_RECONNECTING` | Reconnecting |
| `MEETING_STATUS_FAILED` | Failed |
| `MEETING_STATUS_ENDED` | Meeting ended |
| `MEETING_STATUS_WAITINGFORHOST` | Waiting for host |
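A headless bot typically reduces these statuses to a few actions. One possible mapping is sketched here, assuming the bot should exit on both failure and meeting end. `Status` is a hypothetical stand-in for `MeetingStatus`; `BotAction` and `ActionFor` are also hypothetical.

```cpp
// Hypothetical stand-in for the MeetingStatus values listed in the table
enum class Status { Idle, Connecting, InMeeting, Reconnecting, Failed, Ended, WaitingForHost };

// Hypothetical actions for a headless bot
enum class BotAction { Wait, StartCapture, Shutdown };

// Assumption: Failed and Ended are terminal; all other non-InMeeting states mean "wait"
constexpr BotAction ActionFor(Status status) {
    return status == Status::InMeeting
               ? BotAction::StartCapture
               : (status == Status::Failed || status == Status::Ended)
                     ? BotAction::Shutdown
                     : BotAction::Wait;
}

static_assert(ActionFor(Status::Failed) == BotAction::Shutdown,
              "a failed join should not leave the process hanging");
```

Treating `MEETING_STATUS_FAILED` as terminal keeps a container from waiting forever after a rejected join.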

## Authentication Requirements (2026 Update)

> **Important**: Beginning **March 2, 2026**, apps joining meetings outside their account must be authorized.

Options:
- **App Privilege Token (OBF)** - Recommended for bots
- **ZAK Token** - Zoom Access Key
- **On Behalf Token** - For specific use cases

## Resources

- **Official docs**: https://developers.zoom.us/docs/meeting-sdk/linux/
- **API Reference**: https://marketplacefront.zoom.us/sdk/meeting/linux/index.html
- **Headless sample**: https://github.com/zoom/meetingsdk-headless-linux-sample
- **Raw recording sample**: https://github.com/zoom/meetingsdk-linux-raw-recording-sample
- **Auth endpoint**: https://github.com/zoom/meetingsdk-auth-endpoint-sample
