# Meeting SDK macOS 5-Minute Preflight Runbook

Run these checks before starting deep debugging.

## Skill Doc Standard Note

- Skill entrypoint is `SKILL.md`.
- This runbook is an operational convention (recommended), not a required skill file.
- SDK/API names can drift between versions; validate current names against the official docs or `raw-docs/` before release.

## 1) Confirm Integration Surface

- Confirm the app embeds the Meeting SDK on macOS, rather than only opening a REST `join_url`.
- Start with the default (full) UI; move to custom UI only after join/start is stable.
- Wrapper platforms (Web/React Native/Electron) require extra runtime and bridge checks.

## 2) Confirm Required Credentials

- Meeting SDK app credentials (Client ID/Secret).
- Meeting SDK signature/JWT, generated on the backend so the Client Secret never ships in the app.
- Meeting identifiers (`meetingNumber`, password), plus a ZAK when the host start flow needs one.

## 3) Confirm Lifecycle Order

1. Initialize the SDK and register event handlers.
2. Authenticate the SDK with the backend-generated token and wait for the auth result.
3. Join or start the meeting/webinar with role-appropriate credentials.
4. Handle in-meeting events and network/media state updates.
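This order can be enforced with a small guard. The sketch models the lifecycle only and makes no SDK calls; `Phase` and `LifecycleGuard` are names made up for illustration.

```python
from enum import Enum
from typing import Optional


class Phase(Enum):
    """Hypothetical app-side phases, in the required order."""
    NEW = 0
    INITIALIZED = 1     # SDK initialized and handlers registered
    AUTHENTICATED = 2   # auth success reported
    IN_MEETING = 3      # join/start success reported


class LifecycleGuard:
    """Hypothetical guard that rejects out-of-order lifecycle steps."""

    def __init__(self) -> None:
        self.phase = Phase.NEW

    def advance(self, target: Phase) -> None:
        """Move exactly one phase forward, or raise."""
        if target.value != self.phase.value + 1:
            raise RuntimeError(f"cannot go from {self.phase.name} to {target.name}")
        self.phase = target

    def entry_blocker(self, zak_needed: bool, zak: Optional[str] = None) -> Optional[str]:
        """Return why join/start must not be attempted yet, or None if it may."""
        if self.phase is not Phase.AUTHENTICATED:
            return f"expected AUTHENTICATED, got {self.phase.name}"
        # Pass zak_needed=True for host start flows that need a ZAK.
        if zak_needed and not zak:
            return "this host start flow needs a ZAK"
        return None


guard = LifecycleGuard()
guard.advance(Phase.INITIALIZED)
guard.advance(Phase.AUTHENTICATED)
```

Calling `advance` from each success callback, not when the request is sent, keeps the guard aligned with what the SDK has actually confirmed.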

## 4) Confirm Event/State Handling

- Correlate meeting/session state changes with participant identity and role.
- Handle reconnect/waiting-room transitions explicitly.
- Keep callback/promise/event handlers idempotent to avoid duplicate actions.
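One way to combine these three rules is to store the last known role and state per participant and act only on changes. In this sketch, `State`, `ParticipantTracker`, and the action strings are hypothetical; map them to the real SDK status values for the version in use.

```python
from enum import Enum, auto
from typing import Optional


class State(Enum):
    """Hypothetical app-side states, not SDK enum names."""
    WAITING_ROOM = auto()
    IN_MEETING = auto()
    RECONNECTING = auto()


class ParticipantTracker:
    """Turns possibly duplicated events into at most one action per change."""

    def __init__(self) -> None:
        self._last: dict[str, tuple[str, State]] = {}

    def on_event(self, participant_id: str, role: str, state: State) -> Optional[str]:
        previous = self._last.get(participant_id)
        if previous == (role, state):
            return None  # repeat of the last event: nothing to do
        self._last[participant_id] = (role, state)

        previous_state = previous[1] if previous else None
        if previous_state is state:
            return "apply_role"  # same state, so only the role changed
        if state is State.WAITING_ROOM:
            return "show_waiting_room"
        if state is State.RECONNECTING:
            return "show_reconnecting"
        # Back from a reconnect: refresh state instead of repeating setup.
        if previous_state is State.RECONNECTING:
            return "resync"
        return "setup_media"


tracker = ParticipantTracker()
events = [State.WAITING_ROOM, State.IN_MEETING, State.IN_MEETING,
          State.RECONNECTING, State.IN_MEETING]
actions = [tracker.on_event("p1", "attendee", s) for s in events]
```

The repeated `IN_MEETING` event yields no action, and the return from `RECONNECTING` triggers a resync rather than a second media setup.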

## 5) Confirm Cleanup + Upgrade Posture

- Leave the meeting first, then release SDK resources.
- Remove listeners/subscriptions during component/app teardown.
- Re-check the quarterly minimum-version enforcement windows before shipping an update.
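A minimal teardown sketch, assuming cleanup should run in reverse order of setup. `FakeSdk`, `MeetingSession`, and the step names are hypothetical stand-ins for real SDK calls, and auth is omitted for brevity.

```python
from contextlib import ExitStack


class FakeSdk:
    """Hypothetical stand-in that records calls instead of making them."""

    def __init__(self) -> None:
        self.calls: list[str] = []

    def record(self, name: str) -> None:
        self.calls.append(name)


class MeetingSession:
    """Pairs each setup step with its undo step."""

    def __init__(self, sdk: FakeSdk) -> None:
        self._sdk = sdk
        self._cleanup = ExitStack()

    def _step(self, action: str, undo: str) -> None:
        self._sdk.record(action)
        # Registered after the action, so only completed steps get undone.
        self._cleanup.callback(self._sdk.record, undo)

    def open(self) -> None:
        self._step("init", undo="release")
        self._step("add_listeners", undo="remove_listeners")
        self._step("join", undo="leave")

    def close(self) -> None:
        # Runs undo steps last-in, first-out; a second call does nothing.
        self._cleanup.close()


sdk = FakeSdk()
session = MeetingSession(sdk)
session.open()
session.close()
session.close()
```

Reverse order keeps listeners attached during `leave`. If leaving is asynchronous in the real SDK, wait for its confirmation before removing listeners.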

## 6) Quick Probes

- Init/auth succeeds before join/start attempt.
- Join/start flow completes once on target platform without stale state.
- Core media controls (audio/video/share) respond to expected events.
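These probes can be automated against an ordered event trace logged by the app. The event names (`init_ok`, `join_attempt`, `audio_ack`, and so on) and `run_probes` are hypothetical, and stale state is only approximated here by counting join completions.

```python
MEDIA_CONTROLS = ("audio", "video", "share")


def run_probes(trace: list[str]) -> list[str]:
    """Return one message per failed probe; an empty list means all passed."""
    failures = []

    # Probe 1: init and auth must succeed before the first join attempt.
    cutoff = trace.index("join_attempt") if "join_attempt" in trace else len(trace)
    for step in ("init_ok", "auth_ok"):
        if step not in trace[:cutoff]:
            failures.append(f"{step} missing before join_attempt")

    # Probe 2: join completes exactly once.
    joins = trace.count("join_ok")
    if joins != 1:
        failures.append(f"join_ok seen {joins} times")

    # Probe 3: each control's first request is followed by a matching event.
    for control in MEDIA_CONTROLS:
        request, ack = f"{control}_request", f"{control}_ack"
        if request not in trace:
            failures.append(f"{control} not exercised")
        elif ack not in trace[trace.index(request):]:
            failures.append(f"{control} got no matching event")

    return failures


# Hypothetical event names, emitted by the app's own logging.
healthy_trace = [
    "init_ok", "auth_ok", "join_attempt", "join_ok",
    "audio_request", "audio_ack",
    "video_request", "video_ack",
    "share_request", "share_ack",
]
```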

## 7) Fast Decision Tree

- 401/signature errors -> check backend signature claims, clock skew, and app credential mismatches.
- UI loads but cannot join -> check for a wrong role, ZAK, or password field, or invalid meeting data.
- Duplicate or missing events -> check for listeners attached multiple times or detached too early.
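For the 401/signature branch, the candidate causes can be separated offline on the backend. This sketch assumes an HS256 JWT with `appKey`, `iat`, and `exp` claims; `diagnose_jwt`, `sample_token`, and the 60-second skew tolerance are hypothetical.

```python
import base64
import hashlib
import hmac
import json


def _decode(segment: str) -> bytes:
    """Base64url-decode a JWT segment, restoring stripped padding."""
    return base64.urlsafe_b64decode(segment + "=" * (-len(segment) % 4))


def _encode(data: bytes) -> str:
    return base64.urlsafe_b64encode(data).rstrip(b"=").decode("ascii")


def _sign(signing_input: str, secret: str) -> bytes:
    return hmac.new(secret.encode("utf-8"), signing_input.encode("ascii"),
                    hashlib.sha256).digest()


def diagnose_jwt(token: str, client_id: str, client_secret: str,
                 now: int, max_skew_s: int = 60) -> list[str]:
    """Hypothetical triage helper: list likely causes of a rejected token."""
    header, payload, signature = token.split(".")
    claims = json.loads(_decode(payload))
    findings = []

    expected = _sign(f"{header}.{payload}", client_secret)
    if not hmac.compare_digest(expected, _decode(signature)):
        findings.append("signature mismatch")

    # Assumption: these claim names; verify against current docs.
    missing = [c for c in ("appKey", "iat", "exp") if c not in claims]
    if missing:
        return findings + [f"missing claims: {', '.join(missing)}"]

    if claims["appKey"] != client_id:
        findings.append("client ID mismatch")
    if claims["iat"] > now + max_skew_s:
        findings.append("iat in the future")
    if claims["exp"] <= now:
        findings.append("token expired")
    return findings


def sample_token(claims: dict, secret: str) -> str:
    """Build a throwaway token for exercising diagnose_jwt."""
    body = ".".join(_encode(json.dumps(p).encode("utf-8"))
                    for p in ({"alg": "HS256", "typ": "JWT"}, claims))
    return f"{body}.{_encode(_sign(body, secret))}"


demo = sample_token({"appKey": "id-1", "iat": 1000, "exp": 8200}, "secret-1")
```

A signature or client ID mismatch points to credentials, a future `iat` points to clock skew, and a missing claim points to the backend payload.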

## 8) Source Checkpoints

### Official docs

- https://developers.zoom.us/docs/meeting-sdk/macos/
- https://marketplacefront.zoom.us/sdk/meeting/macos/annotated.html

### Raw docs in repo

- `raw-docs/developers.zoom.us/docs/meeting-sdk/macos/`
- `raw-docs/marketplacefront.zoom.us/sdk/meeting-sdk/macos/`
