---
name: zoom-meeting-sdk-macos
description: |
  Zoom Meeting SDK for native macOS apps. Use when embedding Zoom meetings in a macOS app with
  the default or custom UI, PKCE + SDK auth, host start/join flows, and desktop meeting feature controllers.
user-invocable: false
triggers:
  - "meeting sdk macos"
  - "zoom macos sdk"
  - "mac sdk meeting"
  - "mac custom ui"
  - "mac default ui"
  - "join meeting mac"
  - "start meeting mac"
---

# Zoom Meeting SDK (macOS)

Use this skill when building native macOS apps that embed Zoom meetings through the Meeting SDK.

## Start Here

1. [macos.md](macos.md)
2. [concepts/lifecycle-workflow.md](concepts/lifecycle-workflow.md)
3. [concepts/architecture.md](concepts/architecture.md)
4. [examples/join-start-pattern.md](examples/join-start-pattern.md)
5. [scenarios/high-level-scenarios.md](scenarios/high-level-scenarios.md)
6. [references/macos-reference-map.md](references/macos-reference-map.md)
7. [references/environment-variables.md](references/environment-variables.md)
8. [references/versioning-and-compatibility.md](references/versioning-and-compatibility.md)
9. [troubleshooting/common-issues.md](troubleshooting/common-issues.md)

## Key Sources

- Docs: https://developers.zoom.us/docs/meeting-sdk/macos/
- API reference: https://marketplacefront.zoom.us/sdk/meeting/macos/annotated.html
- Broader Meeting SDK guide: [../SKILL.md](../SKILL.md)

## Operations

- [RUNBOOK.md](RUNBOOK.md) - 5-minute preflight and debugging checklist.
