# macOS Architecture

## Layer Model

- App shell (AppKit/SwiftUI integration layer).
- Meeting coordinator (state machine for joining or starting a meeting).
- SDK service/controller layer (`ZoomSDK` class plus service delegates).
- Backend signing/token service.
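
The meeting coordinator layer can be modeled as a transition table. This is a minimal, SDK-independent sketch in Python (the app itself would likely express it in Swift or Objective-C). All state names, event names, and the `MeetingCoordinator` class are hypothetical and do not come from the Meeting SDK.

```python
from enum import Enum, auto


class State(Enum):
    """Hypothetical coordinator states; not Meeting SDK status values."""
    IDLE = auto()
    FETCHING_TOKEN = auto()
    AUTHENTICATING = auto()
    CONNECTING = auto()
    IN_MEETING = auto()
    FAILED = auto()


# Assumed legal transitions: (current state, event) -> next state.
TRANSITIONS = {
    (State.IDLE, "join_or_start"): State.FETCHING_TOKEN,
    (State.FETCHING_TOKEN, "token_ready"): State.AUTHENTICATING,
    (State.AUTHENTICATING, "auth_ok"): State.CONNECTING,
    (State.CONNECTING, "connected"): State.IN_MEETING,
    (State.IN_MEETING, "ended"): State.IDLE,
    (State.FAILED, "reset"): State.IDLE,
}


class MeetingCoordinator:
    """Hypothetical coordinator that owns the join/start state."""

    def __init__(self) -> None:
        self.state = State.IDLE

    def handle(self, event: str) -> State:
        # An error in any non-idle state moves the coordinator to FAILED.
        if event == "error" and self.state is not State.IDLE:
            self.state = State.FAILED
            return self.state
        next_state = TRANSITIONS.get((self.state, event))
        if next_state is None:
            # Out-of-order events are rejected and the state is left unchanged.
            raise ValueError(f"{event!r} is not valid in {self.state.name}")
        self.state = next_state
        return self.state
```

With this shape, the app shell only sends user events and renders `state`, while the SDK layer only translates delegate callbacks into events. A second join click during `CONNECTING` is rejected by the coordinator instead of reaching the SDK.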

## Reference Flow

```text
macOS App -> Meeting Coordinator -> Backend Signature Service -> Meeting SDK
   ^               |                         |                    |
   |               v                         v                    v
User actions   State + retry policy      Role/token policy   Service delegates
```
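
The two policy boxes in the diagram can be sketched as follows: the backend applies the role/token policy and signs, and the coordinator applies the retry policy. This is a minimal sketch using an HS256-signed JWT and exponential backoff. `SignatureService` and `fetch_token` are hypothetical; check the required claims against the Meeting SDK authentication documentation.

```python
import base64
import hashlib
import hmac
import json
import time


def b64url(raw: bytes) -> str:
    """Base64url without padding, as used for JWT segments."""
    return base64.urlsafe_b64encode(raw).rstrip(b"=").decode("ascii")


class SignatureService:
    """Hypothetical backend: the secret never leaves this process."""

    def __init__(self, sdk_key: str, secret: bytes, hosts: set, ttl_seconds: int = 60 * 60 * 2):
        self._sdk_key = sdk_key
        self._secret = secret
        self._hosts = hosts
        self._ttl = ttl_seconds  # 2 hours

    def issue(self, user: str, meeting_number: str, role: int) -> str:
        # Role policy: only known hosts may request role 1 (0 = participant, 1 = host).
        if role == 1 and user not in self._hosts:
            raise PermissionError(f"{user} may not start meetings")
        iat = int(time.time()) - 30
        exp = iat + self._ttl
        header = {"alg": "HS256", "typ": "JWT"}
        # Meeting SDK signature claims.
        claims = {
            "sdkKey": self._sdk_key,
            "mn": "".join(c for c in str(meeting_number) if c.isdigit()),
            "role": role,
            "iat": iat,
            "exp": exp,
            "tokenExp": exp,
        }
        signing_input = ".".join(
            b64url(json.dumps(part).encode("utf-8")) for part in (header, claims)
        )
        digest = hmac.new(
            self._secret, signing_input.encode("ascii"), hashlib.sha256
        ).digest()
        return f"{signing_input}.{b64url(digest)}"


def fetch_token(issue, user, meeting_number, role, attempts=3, base_delay=0.5, sleep=time.sleep):
    """Hypothetical coordinator-side retry policy around the backend call."""
    for attempt in range(attempts):
        try:
            return issue(user, meeting_number, role)
        except ConnectionError:
            # Only connection failures are retried; policy denials propagate.
            if attempt == attempts - 1:
                raise
            sleep(base_delay * 2 ** attempt)
```

In a deployed system `issue` would be an authenticated network call, and the coordinator would pass the returned token to the SDK layer. A role denial is not retried because repeating the same request cannot change the backend's answer.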

## Why This Split

- Keeps signing and token logic out of the desktop client.
- Makes the order of controller setup and delegate registration explicit.
- Limits how much of the app an SDK upgrade regression can affect.
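
One way to get the ordering and upgrade benefits is to route every SDK call through a single adapter. This is a minimal sketch assuming a callback-based SDK that drops results when no delegate is registered. `FakeSDK`, `SDKAdapter`, and all of their methods are hypothetical stand-ins, not the `ZoomSDK` API.

```python
class FakeSDK:
    """Hypothetical stand-in for a delegate-based SDK (not the ZoomSDK API)."""

    def __init__(self) -> None:
        self.auth_delegate = None
        self.joined_meeting = None

    def authenticate(self, token: str) -> None:
        # Assumption: the result is lost if no delegate is registered yet.
        if self.auth_delegate is not None:
            self.auth_delegate(bool(token))

    def join(self, meeting_id: str) -> None:
        self.joined_meeting = meeting_id


class SDKAdapter:
    """Hypothetical adapter: the only type that touches the SDK directly."""

    def __init__(self, sdk: FakeSDK, on_event) -> None:
        self._sdk = sdk
        self._on_event = on_event  # reports app-level events upward
        self._pending_meeting = None
        # Step 1: register the delegate before any SDK request can be made.
        self._sdk.auth_delegate = self._auth_finished

    def connect(self, token: str, meeting_id: str) -> None:
        # Step 2: remember the target meeting, then authenticate.
        self._pending_meeting = meeting_id
        self._sdk.authenticate(token)

    def _auth_finished(self, ok: bool) -> None:
        # Step 3: join only from a successful authentication callback.
        meeting_id, self._pending_meeting = self._pending_meeting, None
        if not ok:
            self._on_event("auth_failed")
            return
        self._on_event("auth_ok")
        self._sdk.join(meeting_id)
```

Because registration happens in the constructor, callers cannot authenticate through the adapter before the delegate exists. If an SDK upgrade renames a method or changes a callback, the edit stays inside the adapter and the upper layers keep receiving the same events.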
