# macOS Lifecycle Workflow

## Core Sequence

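1. Start the app and initialize the SDK.
2. Authenticate the SDK and wait for the auth callback to report success.
3. Select the flow: join an existing meeting or start one as host.
4. Register meeting controllers, then activate in-meeting features.
5. Handle leaving the meeting or the meeting ending.
6. Clean up the SDK, then tear down the process.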
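
One way to keep these steps in order is to track them as a small state machine and reject out-of-order calls. This is a minimal, SDK-independent sketch in Python: the names `Phase`, `Lifecycle`, and `advance` are hypothetical and are not Zoom SDK APIs. The transitions follow the sequence listed above.

```python
from enum import Enum, auto


class Phase(Enum):
    """Hypothetical app-side phases; not Zoom SDK types."""
    IDLE = auto()
    INITIALIZED = auto()    # step 1 done
    AUTHENTICATED = auto()  # step 2 done
    CONNECTING = auto()     # step 3: join or start requested
    IN_MEETING = auto()     # step 4
    ENDED = auto()          # step 5
    CLEANED_UP = auto()     # step 6


# Allowed next phases, in the order of the core sequence.
ALLOWED = {
    Phase.IDLE: {Phase.INITIALIZED},
    Phase.INITIALIZED: {Phase.AUTHENTICATED},
    Phase.AUTHENTICATED: {Phase.CONNECTING},
    Phase.CONNECTING: {Phase.IN_MEETING},
    Phase.IN_MEETING: {Phase.ENDED},
    Phase.ENDED: {Phase.CLEANED_UP},
    Phase.CLEANED_UP: set(),
}


class Lifecycle:
    """Hypothetical guard that enforces the order of the core sequence."""

    def __init__(self) -> None:
        self.phase = Phase.IDLE

    def advance(self, target: Phase) -> None:
        """Move to target, or raise if that would skip a step."""
        if target not in ALLOWED[self.phase]:
            raise RuntimeError(f"invalid transition: {self.phase.name} -> {target.name}")
        self.phase = target
```

In an app, each `advance` call would sit where the corresponding step is handled, so a join attempted before auth succeeds fails immediately with a clear message.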

## Failure Domains

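- Auth: the signature does not match the credentials the SDK expects.
- Join/start: the parameters passed do not match the meeting or the selected flow.
- Custom UI mode: delegates or controllers are set up in the wrong order.
- In-meeting features: the user's permission or role does not allow the feature (recording, breakout rooms, webinar).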
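
Because each domain names a particular part of the lifecycle, the stage where a failure appears can narrow down what to check first. This is a rough triage sketch in Python: `Stage`, `Domain`, and `domains_to_check` are hypothetical names.

```python
from enum import Enum, auto
from typing import List


class Stage(Enum):
    """Hypothetical label for where the failure was observed."""
    AUTH = auto()
    JOIN_OR_START = auto()
    CONTROLLER_SETUP = auto()
    FEATURE = auto()


class Domain(Enum):
    """The four failure domains."""
    AUTH_SIGNATURE = "auth/signature mismatch"
    JOIN_START_PARAMS = "join/start parameter mismatch"
    ORDERING = "delegate/controller ordering in custom UI mode"
    PERMISSION_OR_ROLE = "feature permission or role mismatch"


# The listed failure domain that names each stage.
PRIMARY = {
    Stage.AUTH: Domain.AUTH_SIGNATURE,
    Stage.JOIN_OR_START: Domain.JOIN_START_PARAMS,
    Stage.CONTROLLER_SETUP: Domain.ORDERING,
    Stage.FEATURE: Domain.PERMISSION_OR_ROLE,
}


def domains_to_check(stage: Stage) -> List[Domain]:
    """Return candidate domains (hypothetical helper)."""
    candidates = [PRIMARY[stage]]
    return candidates
```

For example, a recording failure maps to `Stage.FEATURE`, which suggests checking permission and role.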
