# macOS Join/Start Pattern

## Join (attendee)

1. Get a short-lived signature from the backend.
2. Initialize and authenticate the SDK, then confirm the auth callback reports success before continuing.
3. Join with the meeting number and passcode.
4. Register the required meeting delegates before enabling user interaction.
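
The ordering of these steps can be modeled independently of the SDK. This is a minimal sketch, assuming a hypothetical `StubClient` in place of the real macOS SDK objects. `JoinFlow`, `fetch_signature`, and every method name are illustrative and are not Zoom APIs. It shows the join being issued from inside the auth callback, with interaction staying disabled until delegates are registered.

```python
from typing import Callable, List, Optional


class StubClient:
    """Hypothetical stand-in for the SDK; records calls instead of networking."""

    def __init__(self, auth_ok: bool) -> None:
        self.auth_ok = auth_ok
        self.calls: List[str] = []

    def authenticate(self, signature: str, on_result: Callable[[bool], None]) -> None:
        self.calls.append("authenticate")
        on_result(self.auth_ok)  # Fires immediately here; a real SDK may call back later.

    def join(self, meeting_number: str, passcode: str) -> None:
        self.calls.append("join")

    def register_delegates(self) -> None:
        self.calls.append("register_delegates")


class JoinFlow:
    """Hypothetical coordinator for the four attendee steps."""

    def __init__(self, client: StubClient, fetch_signature: Callable[[str], str]) -> None:
        self._client = client
        self._fetch_signature = fetch_signature  # Assumed wrapper around a backend call.
        self.interaction_enabled = False
        self.error: Optional[str] = None

    def run(self, meeting_number: str, passcode: str) -> None:
        signature = self._fetch_signature(meeting_number)  # Step 1

        def on_auth(ok: bool) -> None:
            if not ok:  # Step 2: stop here if authentication failed.
                self.error = "SDK authentication failed"
                return
            self._client.join(meeting_number, passcode)  # Step 3
            self._client.register_delegates()  # Step 4
            self.interaction_enabled = True

        self._client.authenticate(signature, on_auth)
```

Any delegate that must observe the join itself, such as a meeting status listener, likely needs to be registered before the join call so early events are not missed.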

## Start (host)

1. Get the host `ZAK` (Zoom Access Key) and a role-aware signature from the backend.
2. Start the meeting with the host's `ZAK`.
3. Enable host-only controls only after verifying host privileges.

## Guardrails

- Keep the SDK secret on the backend; never ship it in the client.
- Verify that delegate callbacks fire in both default UI and custom UI modes.
- Handle leave and end transitions explicitly so cleanup always runs.
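
One way to satisfy the cleanup guardrail is to route both transitions through a single idempotent teardown path. This is a minimal sketch, assuming hypothetical status strings (`"left"`, `"ended"`) and a hypothetical `MeetingSession` wrapper; the real SDK reports status through its own types.

```python
from contextlib import ExitStack
from typing import Callable


class MeetingSession:
    """Hypothetical wrapper that owns per-meeting teardown work."""

    # Assumed status names standing in for the SDK's own values.
    TERMINAL = frozenset({"left", "ended"})

    def __init__(self) -> None:
        self._cleanups = ExitStack()

    def add_cleanup(self, action: Callable[[], None]) -> None:
        self._cleanups.callback(action)

    def on_status(self, status: str) -> None:
        if status in self.TERMINAL:
            # close() runs callbacks in reverse registration order and empties
            # the stack, so a second terminal status does nothing.
            self._cleanups.close()
```

Registering each cleanup action next to the setup it undoes (for example, clearing a delegate or closing a custom UI window) keeps the leave and end paths from drifting apart.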
