# Meeting SDK macOS Guide

## Scope

Covers macOS Meeting SDK integration for the default and custom UI, authentication, joining and starting meetings, and in-meeting feature controllers.

## Validation Snapshot

- Docs coverage includes the get-started, integrate, start/join/auth path, default UI, custom UI, service quality, and error-code pages.
- The API reference snapshot includes class/protocol maps, globals/functions pages, and file-level references.
- Local package checked: `zoom-sdk-macos-6.7.6.75900` with `ZoomSDKSample` and native macOS app sources.
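
The snapshot is tied to one package build, so it can help to confirm that a local package matches it before relying on these notes. A minimal sketch, assuming package names keep the `zoom-sdk-macos-<major>.<minor>.<patch>.<build>` pattern seen in the checked package; `parse_sdk_version` and `matches_snapshot` are hypothetical helpers, not part of the SDK.

```python
import re

# Package name recorded in the validation snapshot.
VALIDATED_PACKAGE = "zoom-sdk-macos-6.7.6.75900"

# Assumption: names end in four dot-separated numbers, as in the checked package.
PACKAGE_PATTERN = re.compile(r"zoom-sdk-macos-(\d+(?:\.\d+){3})")


def parse_sdk_version(package_name: str) -> tuple[int, ...]:
    """Hypothetical helper: return the numeric version parts of a package name."""
    match = PACKAGE_PATTERN.fullmatch(package_name)
    if match is None:
        raise ValueError(f"unrecognized package name: {package_name!r}")
    return tuple(int(part) for part in match.group(1).split("."))


def matches_snapshot(package_name: str) -> bool:
    """Hypothetical helper: True only if all four parts equal the validated build."""
    return parse_sdk_version(package_name) == parse_sdk_version(VALIDATED_PACKAGE)


if __name__ == "__main__":
    print(parse_sdk_version(VALIDATED_PACKAGE))  # (6, 7, 6, 75900)
    print(matches_snapshot(VALIDATED_PACKAGE))   # True
```

Parsing into integer tuples also keeps ordering numeric: a minor version of 10 sorts after 9, which a plain string comparison gets wrong.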

## Practical Guidance

1. Get the default UI flow stable first.
2. Add custom UI and advanced controls incrementally, one feature at a time.
3. Re-validate the immersive, share, and annotation feature paths after each SDK upgrade.
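
The steps above can be sketched as an ordered checklist that gates later work on earlier work and reopens the upgrade-sensitive paths when the SDK version changes. A minimal sketch, assuming each check is run separately (by hand or in CI) and only its result is recorded here; `RolloutTracker`, the check names, and the `"next-build"` version label are hypothetical and do not call the SDK.

```python
from dataclasses import dataclass, field
from typing import Optional

# Hypothetical check names, ordered to mirror the guidance steps.
CHECK_ORDER = (
    "default_ui",         # step 1: stable baseline
    "custom_ui",          # step 2: incremental additions
    "advanced_controls",
    "immersive",          # step 3: revisited after each upgrade
    "share",
    "annotation",
)
UPGRADE_SENSITIVE = {"immersive", "share", "annotation"}


@dataclass
class RolloutTracker:
    """Hypothetical tracker for which checks have passed so far."""

    sdk_version: str
    passed: set[str] = field(default_factory=set)

    def next_check(self) -> Optional[str]:
        """Return the first check not yet passed, or None when all have passed."""
        return next((c for c in CHECK_ORDER if c not in self.passed), None)

    def record_pass(self, check: str) -> None:
        """Accept a result only for the next check, enforcing the order."""
        expected = self.next_check()
        if check != expected:
            raise ValueError(f"expected {expected!r}, got {check!r}")
        self.passed.add(check)

    def upgrade(self, new_version: str) -> None:
        """On a version change, clear the results for upgrade-sensitive paths."""
        if new_version != self.sdk_version:
            self.sdk_version = new_version
            self.passed -= UPGRADE_SENSITIVE


if __name__ == "__main__":
    tracker = RolloutTracker("6.7.6.75900")
    for name in CHECK_ORDER:
        tracker.record_pass(name)
    print(tracker.next_check())    # None
    tracker.upgrade("next-build")  # hypothetical version label
    print(tracker.next_check())    # immersive
```

Only the three paths named in step 3 are cleared here; a stricter policy could clear every result on upgrade.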
