# macOS Meeting SDK Environment Variables

| Variable | Required | Purpose | Where to find |
| --- | --- | --- | --- |
| `ZOOM_SDK_KEY` | Yes | SDK signing identity | Zoom Marketplace -> Meeting SDK app -> App Credentials |
| `ZOOM_SDK_SECRET` | Yes (backend only) | Server-side signing secret | Zoom Marketplace -> Meeting SDK app -> App Credentials |
| `ZOOM_MEETING_NUMBER` | To join or start a meeting | Meeting identifier | Zoom invite / web portal / Meetings API |
| `ZOOM_MEETING_PASSWORD` | If the meeting has a passcode | Meeting passcode | Zoom invite details / Meetings API |
| `ZOOM_ROLE` | Yes | Signature role (`0` attendee, `1` host) | App business logic |
| `ZOOM_ZAK` | To start a meeting as host | Host authorization token (Zoom Access Key) | Zoom REST API token flow |
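
The `Required` column can be turned into a startup check. This is a minimal sketch, assuming all variables live in one environment (a backend service or local test harness, not the shipped app). The `check_env` helper and its `mode` and `needs_passcode` parameters are hypothetical and not part of the Zoom SDK.

```python
import os
from typing import List, Mapping

# Rows marked "Yes" in the table. Assumption: this runs on the backend,
# so ZOOM_SDK_SECRET is expected in the same environment.
ALWAYS_REQUIRED = ("ZOOM_SDK_KEY", "ZOOM_SDK_SECRET", "ZOOM_ROLE")


def check_env(env: Mapping[str, str], mode: str, needs_passcode: bool = False) -> List[str]:
    """Hypothetical helper: list configuration problems for a "join" or "start" flow."""
    if mode not in ("join", "start"):
        raise ValueError("mode must be 'join' or 'start'")

    # Both flows need the meeting number.
    required = list(ALWAYS_REQUIRED) + ["ZOOM_MEETING_NUMBER"]
    if needs_passcode:
        required.append("ZOOM_MEETING_PASSWORD")
    if mode == "start":
        # Starting as host also needs the ZAK.
        required.append("ZOOM_ZAK")

    # Unset and empty values both count as missing.
    problems = [f"missing {name}" for name in required if not env.get(name)]

    role = env.get("ZOOM_ROLE")
    if role and role not in ("0", "1"):
        problems.append("ZOOM_ROLE must be 0 (attendee) or 1 (host)")
    return problems


if __name__ == "__main__":
    # Report variable names only; never print their values.
    for problem in check_env(os.environ, "join"):
        print(problem)
```

Returning a list instead of raising on the first gap reports every missing variable in one run.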

## Notes

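- Generate signatures on the backend; never ship `ZOOM_SDK_SECRET` inside the macOS app.
- For desktop distribution, supply tokens such as the signature and `ZOOM_ZAK` at runtime, and keep them out of config files checked into version control.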
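
Backend signing might look like the following minimal sketch, assuming the signature is an HS256 JWT. The claim names (`appKey`, `mn`, `role`, `iat`, `exp`, `tokenExp`) and the two-hour lifetime are assumptions to verify against the Meeting SDK authorization docs for your SDK version. The `make_sdk_signature` helper and its parameters are hypothetical.

```python
import base64
import hashlib
import hmac
import json
import time
from typing import Mapping, Optional


def _b64url(data: bytes) -> str:
    """Base64url-encode without padding, as JWT segments require."""
    return base64.urlsafe_b64encode(data).rstrip(b"=").decode("ascii")


def make_sdk_signature(
    env: Mapping[str, str],
    ttl_seconds: int = 7200,  # assumption: two-hour lifetime
    now: Optional[int] = None,
) -> str:
    """Hypothetical backend helper: return an HS256 JWT signed with ZOOM_SDK_SECRET."""
    iat = int(time.time()) if now is None else now
    header = {"alg": "HS256", "typ": "JWT"}
    # Assumption: claim names and value types; confirm them against the Zoom docs.
    payload = {
        "appKey": env["ZOOM_SDK_KEY"],
        "mn": env["ZOOM_MEETING_NUMBER"],
        "role": int(env["ZOOM_ROLE"]),
        "iat": iat,
        "exp": iat + ttl_seconds,
        "tokenExp": iat + ttl_seconds,
    }

    # The signing input is "<header>.<payload>", each segment as encoded compact JSON.
    signing_input = ".".join(
        _b64url(json.dumps(part, separators=(",", ":")).encode("utf-8"))
        for part in (header, payload)
    )
    digest = hmac.new(
        env["ZOOM_SDK_SECRET"].encode("utf-8"),
        signing_input.encode("ascii"),
        hashlib.sha256,
    ).digest()
    return f"{signing_input}.{_b64url(digest)}"
```

The backend would call `make_sdk_signature(os.environ)` and return only the resulting token to the macOS app. The secret is used as the HMAC key and never appears in the token.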
