# macOS Reference Map

## Sources

- Docs: https://developers.zoom.us/docs/meeting-sdk/macos/
- API Reference: https://marketplacefront.zoom.us/sdk/meeting/macos/annotated.html

## Crawl Coverage Snapshot

- Docs pages captured: `45`
- API reference pages captured: `528`
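
These counts can serve as a baseline for checking a later crawl. The following is a minimal sketch, assuming each captured page is one `.md` file stored under hypothetical `docs/` and `api/` folders; `BASELINE` and `coverage_delta` are illustrative names.

```python
from pathlib import Path

# Page counts recorded in this snapshot, keyed by hypothetical folder name.
BASELINE = {"docs": 45, "api": 528}


def coverage_delta(root: Path) -> dict[str, int]:
    """Return (captured pages - baseline) for each section under root."""
    # Assumption: one .md file per captured page, possibly in subfolders.
    return {
        section: sum(1 for _ in (root / section).rglob("*.md")) - expected
        for section, expected in BASELINE.items()
    }
```

A negative delta may mean an incomplete crawl or removed pages; a positive delta may mean the upstream docs grew.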

## Key API Entry Pages

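- `annotated.md`: annotated class list
- `classes.md`: alphabetical class index
- `files.md`: file list
- `hierarchy.md`: class hierarchy
- `functions*`: class member index pages (all files starting with `functions`)
- `globals*`: file-level symbol index pages (all files starting with `globals`)
- `pages.md`: related pages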
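
Because this list mixes exact file names with wildcard patterns, glob matching is one way to confirm a crawl captured every entry point. A minimal sketch, assuming the starred entries are shell-style globs; `missing_entry_pages` and the sample file list are hypothetical.

```python
from fnmatch import fnmatchcase

# Assumption: entries ending in "*" are shell-style globs over file names.
ENTRY_PATTERNS = [
    "annotated.md",
    "classes.md",
    "files.md",
    "hierarchy.md",
    "functions*",
    "globals*",
    "pages.md",
]


def missing_entry_pages(filenames: list[str]) -> list[str]:
    """Return the patterns that match none of the given file names."""
    return [
        pattern
        for pattern in ENTRY_PATTERNS
        if not any(fnmatchcase(name, pattern) for name in filenames)
    ]


# Hypothetical crawl output that lacks the hierarchy page.
crawled = [
    "annotated.md",
    "classes.md",
    "files.md",
    "functions_a.md",
    "globals.md",
    "pages.md",
]
print(missing_entry_pages(crawled))  # ['hierarchy.md']
```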

## Notable API Surface Areas

- ZoomSDK service/controller interfaces
- Meeting/audio/video/share/webinar/breakout modules
- AI Companion, smart summary, and avatar-related interfaces
- Raw data helper/delegate interfaces

## Drift Signals to Watch

- Frequent growth in the `globals*` pages and controller interfaces.
- New AI Companion and smart summary interfaces added across recent versions.
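
These signals can be checked roughly by diffing the file names of two crawls. A minimal sketch, assuming page names contain the interface name; the keyword patterns, `drift_report`, and the sample file names are hypothetical and are not real SDK pages.

```python
import re

# Assumed keyword patterns, matched against normalized page names.
SIGNALS = {
    "globals": re.compile(r"^globals"),
    "controller": re.compile(r"controller"),
    "ai": re.compile(r"aicompanion|smartsummary"),
}


def drift_report(old: set[str], new: set[str]) -> dict[str, list[str]]:
    """Group pages that exist only in the new crawl by drift signal."""
    added = sorted(new - old)
    return {
        # Drop underscores and lowercase so split words still match.
        signal: [n for n in added if rx.search(n.replace("_", "").lower())]
        for signal, rx in SIGNALS.items()
    }


# Hypothetical file names from two crawls.
previous = {"globals.md", "example_audio_controller.md"}
current = previous | {"globals_enum.md", "example_smart_summary_controller.md"}
print(drift_report(previous, current))
```

A page can appear under more than one signal. This check only sees new pages; growth inside an existing page needs a content diff.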
