# macOS Versioning and Compatibility

## Observed Versions

- Local SDK package: `v6.7.6.75900`
- Docs baseline: the macOS Meeting SDK docs tree that was current when this crawl was captured.

## Compatibility Practices

- Pin the exact SDK package version, and re-test controller/delegate contracts on every upgrade.
- During upgrade testing, verify custom UI features (annotation/share/immersive) first.
- Maintain a release checklist for host-only and webinar-specific flows.
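
These practices can be sketched as a small pre-release script that compares the installed SDK version with the pin and returns the checks to run. This is a minimal sketch that makes no SDK calls. The function names, the check labels, and the four-field version format (inferred from `v6.7.6.75900`) are assumptions, and reading the installed version string is left to your build.

```python
import re

# Pinned package, taken from "Observed Versions".
PINNED_SDK = "v6.7.6.75900"

# Assumption: versions have four numeric fields, with an optional leading "v".
VERSION_RE = re.compile(r"v?(\d+)\.(\d+)\.(\d+)\.(\d+)")

# Hypothetical labels. Custom UI features come first in upgrade testing.
UPGRADE_CHECKS = [
    "custom UI: annotation",
    "custom UI: share",
    "custom UI: immersive",
    "controller/delegate contracts",
]

# Hypothetical labels. Assumption: these run on every release.
RELEASE_CHECKS = ["host-only flows", "webinar-specific flows"]


def parse_version(text):
    """Hypothetical helper: turn a version string into a tuple of ints."""
    match = VERSION_RE.fullmatch(text.strip())
    if match is None:
        raise ValueError(f"unrecognized SDK version: {text!r}")
    return tuple(int(part) for part in match.groups())


def checks_required(installed, pinned=PINNED_SDK):
    """Hypothetical helper: list the checks to run, in order."""
    if parse_version(installed) == parse_version(pinned):
        # Same package as the pin: only the release checklist applies.
        return list(RELEASE_CHECKS)
    # Any difference, even in the last field, triggers the upgrade checks.
    return UPGRADE_CHECKS + RELEASE_CHECKS
```

Comparing all four fields keeps the pin exact, so a change in only the last field still triggers the upgrade checks.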

## Contradiction/Drift Notes

- The docs contain both top-level and nested advanced-feature paths; treat them as two ways of organizing the same documentation, not as separate APIs.
- The changelog in the package points to external links; maintain local upgrade notes that record exact behavior changes.
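
One possible way to keep local upgrade notes usable is to key each note by SDK version, then select the notes that fall between the pinned version and the upgrade target. This is a minimal sketch. The `UpgradeNote` fields, the helper names, and the dot-separated numeric version format are assumptions for illustration, not part of the SDK.

```python
from dataclasses import dataclass


@dataclass(frozen=True)
class UpgradeNote:
    """Hypothetical record for one observed behavior change."""
    version: str  # SDK version where the change was first observed
    area: str     # e.g. "annotation", "share", "webinar"
    change: str   # exact behavior change, in your own words


def version_key(version):
    """Assumption: dot-separated numeric fields, optional leading "v"."""
    return tuple(int(part) for part in version.lstrip("v").split("."))


def notes_between(notes, current, target):
    """Return notes newer than `current`, up to and including `target`, oldest first."""
    low, high = version_key(current), version_key(target)
    selected = [n for n in notes if low < version_key(n.version) <= high]
    return sorted(selected, key=lambda n: version_key(n.version))
```

Comparing numeric tuples instead of raw strings keeps the ordering correct when a field gains a digit (as strings, `"10"` sorts before `"7"`).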
