# macOS High-Level Scenarios

## Scenario 1: Enterprise desktop collaboration app

- Embeds the default UI for fast rollout.
- Adds policy-based host controls.
- Logs meeting lifecycle and quality stats for support analytics.
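
A minimal sketch of the policy gate and support log for this scenario, written in Python as SDK-independent logic that a macOS app would port to Swift or Objective-C. `POLICY`, `is_allowed`, `SessionLog`, the action and status strings, and the choice of latency as the quality stat are all assumptions for illustration, not Meeting SDK APIs.

```python
import json
from dataclasses import dataclass, field
from statistics import mean

# Hypothetical policy: action names are illustrative, not SDK identifiers.
POLICY = {"mute_all": True, "lock_meeting": True, "record": False}


def is_allowed(policy: dict, action: str) -> bool:
    """Deny by default: an action missing from the policy is blocked."""
    return policy.get(action, False)


@dataclass
class SessionLog:
    """Hypothetical collector the app would feed from its SDK callbacks."""

    events: list = field(default_factory=list)
    latencies_ms: list = field(default_factory=list)

    def record_status(self, status: str, timestamp: float) -> None:
        # Keep lifecycle events in arrival order so support can replay them.
        self.events.append({"status": status, "ts": timestamp})

    def record_latency(self, latency_ms: float) -> None:
        # Assumption: latency is the quality stat being sampled.
        self.latencies_ms.append(latency_ms)

    def to_json(self) -> str:
        # Report null stats when no samples were collected.
        samples = self.latencies_ms
        return json.dumps({
            "events": self.events,
            "avg_latency_ms": mean(samples) if samples else None,
            "max_latency_ms": max(samples, default=None),
        })


# Placeholder values for a short session.
log = SessionLog()
log.record_status("connecting", 0.0)
log.record_status("in_meeting", 1.5)
log.record_latency(40.0)
log.record_latency(60.0)
print(log.to_json())
```

Denying by default keeps a newly added host action hidden until an administrator enables it in the policy.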

## Scenario 2: Media-rich custom meeting app

- Uses a custom UI for a branded layout and controlled tool access.
- Integrates share, annotation, and immersive features.
- Keeps the default UI as a fallback to reduce release risk.
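
One possible way to decide between the custom UI and the default fallback, sketched in Python as SDK-independent logic. It assumes a kill-switch flag, a count of recent custom UI failures, and a set of features the custom UI implements. `UIMode`, `choose_ui_mode`, its parameters, and the threshold of 2 are hypothetical.

```python
from enum import Enum


class UIMode(Enum):
    """Hypothetical app-level enum, not an SDK type."""

    CUSTOM = "custom"
    DEFAULT = "default"


# Features this scenario needs; the strings are illustrative labels.
REQUIRED_FEATURES = frozenset({"share", "annotation", "immersive"})


def choose_ui_mode(
    custom_enabled: bool,
    recent_failures: int,
    implemented_features: set,
    max_failures: int = 2,  # assumed threshold
) -> UIMode:
    """Return CUSTOM only when every safety condition holds."""
    if not custom_enabled:
        # The kill switch turns the custom UI off for this release.
        return UIMode.DEFAULT
    if recent_failures >= max_failures:
        # Repeated failures suggest the custom UI is unstable here.
        return UIMode.DEFAULT
    if not REQUIRED_FEATURES <= implemented_features:
        # A required feature is missing from the custom UI.
        return UIMode.DEFAULT
    return UIMode.CUSTOM


mode = choose_ui_mode(True, 0, {"share", "annotation"})
print(mode.value)  # prints "default" because "immersive" is missing
```

Keeping the decision in one pure function lets each fallback path be tested without joining a meeting.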

## Scenario 3: Training operations console

- Hosts meetings with role-aware controls.
- Uses the breakout room and participant controllers.
- Runs upgrade compatibility checks before broad deployment.
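
A minimal sketch of role-aware controls and a pre-deployment upgrade gate, in Python and independent of the SDK. The roles, control names, `controls_for`, `ready_for_rollout`, the three-part version format, and all version numbers are assumptions; they are not Meeting SDK identifiers or real compatibility data.

```python
# Hypothetical role-to-control mapping for a training console.
ROLE_CONTROLS = {
    "host": {"create_breakouts", "assign_breakouts", "mute_participant"},
    "assistant": {"assign_breakouts", "mute_participant"},
    "trainee": set(),
}


def controls_for(role: str) -> set:
    """Return the controls to show; unknown roles get none."""
    return set(ROLE_CONTROLS.get(role, set()))


def parse_version(text: str) -> tuple:
    """Assumes a numeric major.minor.patch string."""
    # Integer tuples order correctly where strings do not (10 vs 9).
    return tuple(int(part) for part in text.split("."))


def ready_for_rollout(candidate: str, lowest_tested: str,
                      highest_tested: str, checks: dict) -> bool:
    """Require a version in the tested range and all checks passing."""
    in_range = (parse_version(lowest_tested)
                <= parse_version(candidate)
                <= parse_version(highest_tested))
    # An empty check set counts as unverified, not as passing.
    return in_range and bool(checks) and all(checks.values())


# Placeholder versions and check results.
checks = {"join": True, "breakouts": True, "participant_controls": True}
ok = ready_for_rollout("1.10.0", "1.9.0", "1.12.0", checks)
print(ok)  # prints True
```

Gating on both the version range and per-feature checks catches an upgrade that initializes correctly but breaks a controller the console depends on.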
