# macOS Common Issues

## 1. Join/start flow errors

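- Confirm the signature has not expired and that its role matches the intended path (join or start).
- Confirm the passcode belongs to the meeting identifier being passed.
- For the start path, confirm a valid host token (`ZAK`) is supplied.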
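
The checks above can be sketched as a preflight step that runs before calling join or start. This is a minimal sketch, assuming the signature is a JWT with an `exp` claim and an optional `role` claim (`0` for join, `1` for start). The claim layout, the `passcodes` lookup, and both function names are hypothetical, not SDK APIs.

```python
import base64
import json
import time


def decode_jwt_payload(token):
    """Decode a JWT payload WITHOUT verifying it (diagnostics only)."""
    payload = token.split(".")[1]
    payload += "=" * (-len(payload) % 4)  # restore stripped base64url padding
    return json.loads(base64.urlsafe_b64decode(payload))


def preflight(signature, meeting_id, passcode, passcodes,
              zak=None, starting=False, now=None):
    """Hypothetical helper: list problems likely to break join/start."""
    now = time.time() if now is None else now
    claims = decode_jwt_payload(signature)
    problems = []

    # Assumption: `exp` is a Unix timestamp in seconds.
    if claims.get("exp", 0) <= now:
        problems.append("signature expired")

    # Assumption: role 0 means join and role 1 means start, when present.
    expected_role = 1 if starting else 0
    if "role" in claims and claims["role"] != expected_role:
        problems.append("role mismatch")

    # Assumption: `passcodes` maps meeting identifiers to expected passcodes.
    if passcodes.get(meeting_id) != passcode:
        problems.append("passcode mismatch")

    # Checks presence only; it cannot tell whether the ZAK is still valid.
    if starting and not zak:
        problems.append("missing ZAK")
    return problems
```

Collecting every problem instead of stopping at the first one lets a single log line show all mismatched inputs.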

## 2. Delegate callback gaps

- Register delegates and controllers before using the feature they serve, so early callbacks are not missed.
- Keep strong references to coordinator and service objects for the entire session lifecycle.
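
Both failure modes can be illustrated with a small model. This is a sketch in which the mock service holds its delegate weakly (a common Cocoa convention). `MockService`, `Coordinator`, and `Session` are hypothetical stand-ins, and Python's `weakref` stands in for a weak delegate property.

```python
import weakref


class MockService:
    """Hypothetical service that holds its delegate weakly."""

    def __init__(self):
        self._delegate_ref = None

    def set_delegate(self, delegate):
        self._delegate_ref = weakref.ref(delegate)  # does not keep it alive

    def emit(self, event):
        """Return True if a live delegate received the event."""
        delegate = self._delegate_ref() if self._delegate_ref else None
        if delegate is None:
            return False  # callback silently dropped
        delegate.on_event(event)
        return True


class Coordinator:
    """Hypothetical delegate that records the events it receives."""

    def __init__(self):
        self.events = []

    def on_event(self, event):
        self.events.append(event)


class Session:
    """Hypothetical owner that retains its objects for the whole session."""

    def __init__(self):
        self.service = MockService()
        self.coordinator = Coordinator()  # strong reference
        self.service.set_delegate(self.coordinator)  # register before use


# Gap 1: the feature is used before any delegate is registered.
unregistered = MockService().emit("joined")

# Gap 2: nothing retains the delegate, so CPython frees it immediately.
service = MockService()
service.set_delegate(Coordinator())
unretained = service.emit("joined")

# Fix: the session registers first and keeps the delegate alive.
session = Session()
delivered = session.service.emit("joined")
```

In both gap cases this model raises no error; `emit` returns `False`.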

## 3. Custom UI regressions

- Run the same scenario in the default UI; if it works there, the issue is likely in the custom layer.
- After SDK upgrades, re-check the rendering code and the feature controllers the custom UI depends on.
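
The isolation step can be sketched as a small triage helper. It assumes a hypothetical `run_scenario` callable that runs one scenario in the given UI mode and returns whether it passed; the mode names and result labels are illustrative only.

```python
def isolate(run_scenario):
    """Hypothetical triage: find which layer a regression likely lives in."""
    # Assumption: run_scenario(mode) returns True when the scenario passes.
    if not run_scenario("default"):
        # Fails without any custom code, so look beyond the custom layer.
        return "shared"
    if not run_scenario("custom"):
        # Only the custom UI fails: check rendering and controller wiring.
        return "custom-layer"
    return "not-reproduced"


# Example: a stubbed scenario that passes only in the default UI.
verdict = isolate(lambda mode: mode == "default")
```

Testing the default UI first avoids debugging custom rendering code when the cause is shared by both modes.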

## 4. Version drift

- Re-run feature-level tests for the breakout, share, annotation, and AI Companion modules.
- Compare the API reference map across versions to find renamed or newly required interfaces.
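
The version comparison can be sketched as a diff of two maps. This assumes each API map can be reduced to a dictionary of interface name to a "required" flag; that format, the `diff_api` helper, and the sample names are hypothetical. Rename detection here is a string-similarity heuristic from `difflib`, so its matches are only hints.

```python
import difflib


def diff_api(old, new):
    """Hypothetical helper: compare {name: required} maps of two versions."""
    removed = sorted(set(old) - set(new))
    added = sorted(set(new) - set(old))

    # Heuristic: pair each removed name with the most similar added name.
    renamed = {}
    for name in removed:
        match = difflib.get_close_matches(name, added, n=1, cutoff=0.8)
        if match:
            renamed[name] = match[0]

    # Required now, but previously optional or absent under this name.
    newly_required = sorted(
        name for name, required in new.items()
        if required and not old.get(name, False)
    )
    return {"removed": removed, "added": added,
            "renamed": renamed, "newly_required": newly_required}


# Hypothetical interface names, not real SDK symbols.
old_api = {"onShareStart": False, "onBreakoutOpen": False}
new_api = {"onShareStarted": False, "onBreakoutOpen": True}
report = diff_api(old_api, new_api)
```

Confirm each suggested rename against the release notes before changing call sites.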
