# Meeting SDK React Native 5-Minute Preflight Runbook

Run these checks before deep debugging to rule out common setup errors.

## Skill Doc Standard Note

- The skill entrypoint is `SKILL.md`.
- This runbook is a recommended operational convention, not a required skill file.
- SDK/API names can drift between versions; validate current names against the official docs and `raw-docs/` before release.

## 1) Confirm Integration Surface

- Confirm the app embeds the Meeting SDK for React Native (rather than only opening a REST `join_url`).
- Start with the default/full UI; move to a custom UI only after join/start is stable.
- Wrapper platforms (Web/React Native/Electron) require extra runtime and bridge checks.

## 2) Confirm Required Credentials

- Meeting SDK app credentials (Client ID/Secret).
- Backend-generated Meeting SDK signature/JWT.
- Meeting details (`meetingNumber`, password), plus a ZAK token when the host start flow needs one.
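
A minimal sketch of a client-side check for these inputs. The field names (`jwtToken`, `meetingNumber`, `password`, `zoomAccessToken`) are the ones the React Native wrapper uses; the `missingCredentials` helper is hypothetical.

```typescript
// Input shape; validate the field names against your SDK version.
interface MeetingCredentials {
  jwtToken?: string; // generated by the backend
  meetingNumber?: string;
  password?: string; // optional, since not every meeting sets one
  zoomAccessToken?: string; // ZAK token for host start
}

type MeetingFlow = "join" | "start";

// Returns the required fields that are absent or blank for the given flow.
function missingCredentials(
  flow: MeetingFlow,
  creds: MeetingCredentials,
): (keyof MeetingCredentials)[] {
  const required: (keyof MeetingCredentials)[] = ["jwtToken", "meetingNumber"];
  if (flow === "start") {
    required.push("zoomAccessToken"); // host start passes the ZAK
  }
  return required.filter((field) => !creds[field]?.trim());
}
```

The Client Secret is left out of this shape on purpose: the backend signs the JWT, so the app never needs it.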

## 3) Confirm Lifecycle Order

1. Initialize the SDK and register event handlers.
2. Authenticate the SDK session with the backend-generated token.
3. Join or start the meeting/webinar with role-appropriate credentials.
4. Handle in-meeting events and network/media state updates.
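
One way to catch ordering bugs is a small guard that rejects out-of-sequence steps. This is a sketch: the step labels and `LifecycleGuard` are hypothetical app-side names, not SDK APIs.

```typescript
// Hypothetical labels for the four lifecycle steps.
type LifecycleStep = "init" | "auth" | "joinOrStart" | "inMeeting";

const LIFECYCLE_ORDER: LifecycleStep[] = ["init", "auth", "joinOrStart", "inMeeting"];

class LifecycleGuard {
  private nextIndex = 0;

  // Records a step, throwing if it is skipped ahead to or repeated.
  advance(step: LifecycleStep): void {
    const expected: LifecycleStep | undefined = LIFECYCLE_ORDER[this.nextIndex];
    if (step !== expected) {
      throw new Error(`expected ${expected ?? "no further step"}, got ${step}`);
    }
    this.nextIndex += 1;
  }

  // Restarts the sequence, e.g. after full SDK teardown.
  reset(): void {
    this.nextIndex = 0;
  }
}
```

Calling `advance` from each step's success callback turns a silent ordering mistake into an explicit error.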

## 4) Confirm Event/State Handling

- Correlate meeting/session state changes with participant identity and role.
- Handle reconnect/waiting-room transitions explicitly.
- Keep callback, promise, and event handlers idempotent so a repeated event does not trigger a duplicate action.
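
A minimal sketch of an idempotent state handler with explicit reconnect and waiting-room transitions. The state names, the transition table, and `createStateHandler` are assumptions; map them from the status values your SDK version emits.

```typescript
// Hypothetical app-level states, not SDK enum values.
type MeetingState =
  | "idle"
  | "connecting"
  | "waitingRoom"
  | "inMeeting"
  | "reconnecting"
  | "ended";

// Assumed transition table; adjust it to match observed SDK behavior.
const ALLOWED_TRANSITIONS: Record<MeetingState, MeetingState[]> = {
  idle: ["connecting"],
  connecting: ["waitingRoom", "inMeeting", "ended"],
  waitingRoom: ["connecting", "inMeeting", "ended"],
  inMeeting: ["waitingRoom", "reconnecting", "ended"],
  reconnecting: ["waitingRoom", "inMeeting", "ended"],
  ended: ["connecting"],
};

type HandleResult = "applied" | "duplicate" | "unexpected";

function createStateHandler(
  onChange: (from: MeetingState, to: MeetingState) => void,
): (next: MeetingState) => HandleResult {
  let current: MeetingState = "idle";
  return (next) => {
    if (next === current) return "duplicate"; // repeated event: no side effects
    if (!ALLOWED_TRANSITIONS[current].includes(next)) return "unexpected";
    const previous = current;
    current = next;
    onChange(previous, next); // fires once per accepted transition
    return "applied";
  };
}
```

Log every `unexpected` result: it points to either a gap in the table or a missed event.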

## 5) Confirm Cleanup + Upgrade Posture

- Leave the meeting, then release SDK resources.
- Remove listeners/subscriptions during component/app teardown.
- Re-check Zoom's quarterly minimum-version enforcement windows before shipping an update.
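
The leave, unsubscribe, and release steps can be collected in a last-in, first-out teardown stack. `TeardownStack` is a hypothetical helper, and this sketch assumes synchronous cleanup calls; promise-returning calls would need to be awaited in the same order.

```typescript
// Hypothetical helper: collects cleanup tasks as resources are acquired.
class TeardownStack {
  private tasks: Array<() => void> = [];

  add(task: () => void): void {
    this.tasks.push(task);
  }

  // Runs tasks in reverse registration order and returns any errors thrown.
  // Tasks are removed as they run, so a second call does nothing.
  run(): unknown[] {
    const errors: unknown[] = [];
    let task: (() => void) | undefined;
    while ((task = this.tasks.pop()) !== undefined) {
      try {
        task();
      } catch (error) {
        errors.push(error); // keep going so one failure does not leak the rest
      }
    }
    return errors;
  }
}
```

Registering the SDK release after init, listener removal after subscribing, and leave after join/start makes `run()` leave first and release the SDK last.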

## 6) Quick Probes

- Init/auth succeeds before join/start attempt.
- Join/start flow completes once on target platform without stale state.
- Core media controls (audio/video/share) respond to expected events.
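
These probes can be checked against an ordered event log recorded during one test session. The log labels (`init:ok`, `enter:attempt`, and so on) and `runProbes` are hypothetical app-side names, with `enter` standing for join or start.

```typescript
// Checks a hypothetical ordered event log and returns a message per failed probe.
function runProbes(log: string[]): string[] {
  const failures: string[] = [];

  // Probe 1: init and auth succeed before the first join/start attempt.
  const attemptIndex = log.indexOf("enter:attempt");
  for (const step of ["init:ok", "auth:ok"]) {
    const index = log.indexOf(step);
    if (index === -1 || (attemptIndex !== -1 && index > attemptIndex)) {
      failures.push(`${step} missing or after enter:attempt`);
    }
  }

  // Probe 2: join/start completes exactly once.
  const completions = log.filter((entry) => entry === "enter:ok").length;
  if (completions !== 1) {
    failures.push(`enter:ok seen ${completions} time(s)`);
  }

  // Probe 3: each media control produced at least one state change.
  for (const media of ["audio", "video", "share"]) {
    if (!log.includes(`${media}:changed`)) {
      failures.push(`${media}:changed not seen`);
    }
  }
  return failures;
}
```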

## 7) Fast Decision Tree

- 401/signature errors -> check backend signature claims, clock skew, and mismatched app credentials.
- UI loads but cannot join -> check for a wrong role, ZAK, or password field, or invalid meeting data.
- Duplicate or missing events -> check for listeners attached multiple times or detached too early.
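
For the 401/signature branch, a quick check of the decoded token's time claims can separate skew problems from credential mismatches. This sketch uses the standard JWT `iat` and `exp` claims (seconds since the epoch); `diagnoseTokenTime` and the 60-second tolerance are assumptions, and it does not verify the signature or Zoom-specific claims.

```typescript
interface TokenTimeClaims {
  iat: number; // issued-at, seconds since the epoch
  exp: number; // expiry, seconds since the epoch
}

// Hypothetical helper: lists time-related problems in already-decoded claims.
function diagnoseTokenTime(
  claims: TokenTimeClaims,
  nowSec: number,
  toleranceSec = 60, // assumed allowance for clock skew
): string[] {
  // Values this large are almost certainly milliseconds, not seconds.
  if (claims.iat > 1e11 || claims.exp > 1e11) {
    return ["iat/exp look like milliseconds"];
  }
  const problems: string[] = [];
  if (claims.exp <= claims.iat) problems.push("exp is not after iat");
  if (claims.iat > nowSec + toleranceSec) problems.push("iat is in the future");
  if (claims.exp <= nowSec) problems.push("token expired");
  return problems;
}
```

Pass `Math.floor(Date.now() / 1000)` as `nowSec`. An empty result shifts suspicion to the remaining claims or the app credentials.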

## 8) Source Checkpoints

### Official docs

- https://developers.zoom.us/docs/meeting-sdk/react-native/
- https://marketplacefront.zoom.us/sdk/meeting/reactnative/modules.html

### Raw docs in repo

- `raw-docs/developers.zoom.us/docs/meeting-sdk/react-native/`
- `raw-docs/marketplacefront.zoom.us/sdk/meeting-sdk/reactnative/`
