---
name: zoom-meeting-sdk-react-native
description: Zoom Meeting SDK for React Native. Use when embedding Zoom meetings in React Native iOS/Android apps with @zoom/meetingsdk-react-native, JWT auth, join/start flows, platform setup, and native bridge troubleshooting.
user-invocable: false
triggers:
  - react native meeting sdk
  - zoom react native
  - meetingsdk-react-native
  - join meeting in react native
  - start meeting with zak
  - zoom mobile sdk wrapper
---

# Zoom Meeting SDK (React Native)

Use this skill when building React Native apps that need embedded Zoom meeting join/start flows.

## Quick Links

1. **[Lifecycle Workflow](concepts/lifecycle-workflow.md)** - init -> auth -> join/start -> in-meeting -> cleanup
2. **[Architecture](concepts/architecture.md)** - JS wrapper, native bridge, iOS/Android SDK layers
3. **[High-Level Scenarios](concepts/high-level-scenarios.md)** - practical product patterns
4. **[Setup Guide](examples/setup-guide.md)** - install package + platform requirements
5. **[Join Meeting Pattern](examples/join-meeting-pattern.md)** - JWT + meetingNumber + password
6. **[Start Meeting Pattern](examples/start-meeting-pattern.md)** - ZAK-based host start
7. **[SKILL.md](SKILL.md)** - full navigation

## Core APIs (Wrapper)

The `@zoom/meetingsdk-react-native` wrapper exposes these methods:

- `initSDK(config)`
- `isInitialized()`
- `updateMeetingSetting(config)`
- `joinMeeting(config)`
- `startMeeting(config)`
- `cleanup()`

See: **[Wrapper API](references/wrapper-api.md)**
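
A minimal sketch of how these methods might fit together for the init and join/start steps. The `MeetingSdk` interface and the `enterMeeting` helper are this example's own; check the method signatures against the Wrapper API reference for your installed version.

```typescript
// These config shapes are illustrative, not the package's own types.
interface JoinConfig {
  userName: string;
  meetingNumber: string;
  password?: string;
}

interface StartConfig {
  userName: string;
  meetingNumber: string;
  zoomAccessToken: string; // The host's ZAK.
}

// Hypothetical interface over the subset of wrapper methods used here.
interface MeetingSdk {
  initSDK(config: { jwtToken: string }): Promise<boolean>;
  isInitialized(): Promise<boolean>;
  joinMeeting(config: JoinConfig): Promise<number>;
  startMeeting(config: StartConfig): Promise<number>;
}

// Tagging the request by role makes a ZAK mandatory on the host path.
type MeetingRequest =
  | { role: "attendee"; config: JoinConfig }
  | { role: "host"; config: StartConfig };

// Hypothetical helper: initialize if needed, then join or start.
async function enterMeeting(
  sdk: MeetingSdk,
  jwtToken: string,
  request: MeetingRequest,
): Promise<number> {
  // Skip initSDK when the SDK is already initialized.
  if (!(await sdk.isInitialized())) {
    await sdk.initSDK({ jwtToken });
  }

  const code =
    request.role === "host"
      ? await sdk.startMeeting(request.config)
      : await sdk.joinMeeting(request.config);

  // Return the numeric status/error code from the native layer to the caller.
  return code;
}
```

The helper leaves out `cleanup()` on purpose: in the lifecycle it follows the in-meeting phase, so it belongs in the app's teardown path rather than right after the join or start call.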

## Critical Notes

- The wrapper does not replace native setup: you still need to configure the iOS/Android Meeting SDK dependencies.
- `joinMeeting` and `startMeeting` return numeric status/error codes from the native layer.
- For the host start flow, pass the host's ZAK (Zoom Access Key) as `zoomAccessToken`.
- Generate the JWT on your backend; never embed the SDK secret in the app.
- Current docs note React Native support up to `0.75.4`; Expo is not supported.
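
To illustrate the backend JWT rule, here is a minimal Node.js sketch that signs a token with the SDK secret so only the token reaches the app. HS256 signing, the claim names (`appKey`, `iat`, `exp`, `tokenExp`), the two-hour lifetime, the 30-second backdating, and the function names are assumptions; verify them against [Auth and Token Model](concepts/auth-and-token-model.md) before relying on them.

```typescript
import { Buffer } from "node:buffer";
import { createHmac } from "node:crypto";

// Hypothetical helper: JSON-encode a JWT segment as unpadded base64url.
function encodeSegment(value: object): string {
  return Buffer.from(JSON.stringify(value)).toString("base64url");
}

// Hypothetical helper. Run this on the server only; sdkSecret must not ship in the app.
function createMeetingSdkJwt(
  sdkKey: string,
  sdkSecret: string,
  nowSeconds: number = Math.floor(Date.now() / 1000),
): string {
  const iat = nowSeconds - 30; // Assumption: backdate slightly to tolerate clock skew.
  const exp = iat + 2 * 60 * 60; // Assumption: two-hour lifetime.

  // Assumption: the algorithm and claim names below match what the SDK expects.
  const header = encodeSegment({ alg: "HS256", typ: "JWT" });
  const payload = encodeSegment({ appKey: sdkKey, iat, exp, tokenExp: exp });

  // HS256 signs "header.payload" with HMAC-SHA256, keyed by the secret.
  const signature = createHmac("sha256", sdkSecret)
    .update(`${header}.${payload}`)
    .digest("base64url");

  return `${header}.${payload}.${signature}`;
}
```

One way to use it is behind an authenticated endpoint that reads the key and secret from server configuration and returns only the resulting token to the app.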

## Platform Guides

- **[iOS Setup](references/ios-setup.md)** - Podfile, optional ReplayKit/app group fields
- **[Android Setup](references/android-setup.md)** - Gradle dependency + options mapping
- **[Native Bridge Notes](references/native-bridge-notes.md)** - behavior differences and gotchas

## Troubleshooting

- **[Common Issues](troubleshooting/common-issues.md)**
- **[Version Drift](troubleshooting/version-drift.md)**
- **[Deprecated and Contradictions](troubleshooting/deprecated-and-contradictions.md)**

## Related Skills

- **[zoom-meeting-sdk](../SKILL.md)** - parent Meeting SDK hub
- **[zoom-oauth](../../oauth/SKILL.md)** - auth flow and token management
- **[zoom-general](../../general/SKILL.md)** - cross-product architecture decisions

## Documentation Index

### Start Here

1. [SKILL.md](SKILL.md)
2. [Lifecycle Workflow](concepts/lifecycle-workflow.md)
3. [Architecture](concepts/architecture.md)
4. [Setup Guide](examples/setup-guide.md)

### Concepts

- [Lifecycle Workflow](concepts/lifecycle-workflow.md)
- [Architecture](concepts/architecture.md)
- [Auth and Token Model](concepts/auth-and-token-model.md)
- [High-Level Scenarios](concepts/high-level-scenarios.md)

### Examples

- [Setup Guide](examples/setup-guide.md)
- [Join Meeting Pattern](examples/join-meeting-pattern.md)
- [Start Meeting Pattern](examples/start-meeting-pattern.md)
- [Provider Hook Pattern](examples/provider-hook-pattern.md)

### References

- [Wrapper API](references/wrapper-api.md)
- [Android Setup](references/android-setup.md)
- [iOS Setup](references/ios-setup.md)
- [Native Bridge Notes](references/native-bridge-notes.md)
- [Official Sources](references/official-sources.md)

### Troubleshooting

- [Common Issues](troubleshooting/common-issues.md)
- [Version Drift](troubleshooting/version-drift.md)
- [Deprecated and Contradictions](troubleshooting/deprecated-and-contradictions.md)

## Operations

- [RUNBOOK.md](RUNBOOK.md) - 5-minute preflight and debugging checklist.
