# Architecture

The React Native package wraps the native Zoom Meeting SDKs for iOS and Android.

## Layers

- JS API layer: `@zoom/meetingsdk-react-native`
- Context/hook layer: `ZoomSDKProvider`, `useZoom`
- Native module layer: `RNZoomSDK` (Objective-C on iOS, Java on Android)
- Zoom native SDK layer: MobileRTC (iOS) and ZoomSDK (Android)
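
The layers above can be sketched as a delegation chain. This is a minimal model that traces a `joinMeeting` call from the hook through the JS wrapper and the native module to the native SDK. The `fake*` functions, the `Joiner` interface, the `trace` argument, and the result code `0` are stand-ins, not the real package API.

```typescript
// Stand-in model: none of the fake* functions are the real Zoom API.
type Platform = "ios" | "android";

// Shape shared by every layer in this model; `trace` records the layers a call visits.
interface Joiner {
  joinMeeting(trace: string[]): Promise<number>;
}

// Zoom native SDK layer: stand-in for MobileRTC (iOS) or ZoomSDK (Android).
function fakeNativeSdk(platform: Platform): Joiner {
  return {
    async joinMeeting(trace) {
      trace.push(platform === "ios" ? "MobileRTC" : "ZoomSDK");
      return 0; // placeholder result code
    },
  };
}

// Native module layer: stand-in for RNZoomSDK, calls the native SDK.
function fakeNativeModule(sdk: Joiner): Joiner {
  return {
    joinMeeting(trace) {
      trace.push("RNZoomSDK");
      return sdk.joinMeeting(trace);
    },
  };
}

// JS API layer: stand-in for the JS wrapper (ZoomSDK.ts), calls the native module.
function fakeWrapper(nativeModule: Joiner): Joiner {
  return {
    joinMeeting(trace) {
      trace.push("ZoomSDK.ts");
      return nativeModule.joinMeeting(trace);
    },
  };
}

// Context/hook layer: stand-in for ZoomSDKProvider and useZoom.
function fakeProvider(wrapper: Joiner): () => Joiner {
  const value: Joiner = {
    joinMeeting(trace) {
      trace.push("useZoom");
      return wrapper.joinMeeting(trace);
    },
  };
  return () => value;
}

// Wires the stand-in layers together.
function fakePackage(platform: Platform): () => Joiner {
  return fakeProvider(fakeWrapper(fakeNativeModule(fakeNativeSdk(platform))));
}

const useFakeZoom = fakePackage("ios");
const callPath: string[] = [];
useFakeZoom()
  .joinMeeting(callPath)
  .then(() => console.log(callPath.join(" -> "))); // useZoom -> ZoomSDK.ts -> RNZoomSDK -> MobileRTC
```

In the real package both the native module (iOS Obj-C, Android Java) and the native SDK differ by platform, and `joinMeeting` returns a numeric status/error code from the native layer.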

## Why this matters

- The wrapper and the native SDKs evolve independently, so a wrapper update can change JS signatures on its own schedule.
- Some options apply to only one platform (`logSize` on Android, `bundleResPath` on iOS).
- Numeric error codes come from the native layer and must be looked up in the docs for the platform that produced them.
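
One way to handle the platform differences above is to keep them in small app-owned helpers. This is a minimal sketch: the option names `logSize` and `bundleResPath` come from the list above, and their value types (`number` and `string`) come from the wrapper API reference. The helper names and the sample error table (codes and messages) are hypothetical; real entries belong to the iOS and Android SDK docs.

```typescript
// Hypothetical app-side helpers, not part of @zoom/meetingsdk-react-native.
type Platform = "ios" | "android";

interface PlatformOptions {
  logSize?: number; // Android only
  bundleResPath?: string; // iOS only
}

// Keep only the option that applies to the given platform.
function pickPlatformOptions(platform: Platform, input: PlatformOptions): PlatformOptions {
  if (platform === "android") {
    return input.logSize === undefined ? {} : { logSize: input.logSize };
  }
  return input.bundleResPath === undefined ? {} : { bundleResPath: input.bundleResPath };
}

// One lookup table per platform, so a code is never read against the wrong docs.
type ErrorTables = Record<Platform, Record<number, string>>;

function describeNativeError(platform: Platform, code: number, tables: ErrorTables): string {
  const message = tables[platform][code] ?? "unmapped, check the platform docs";
  return `[${platform}] ${code}: ${message}`;
}

// Placeholder entries (assumption): these are not real Zoom error codes.
const sampleTables: ErrorTables = {
  ios: { 1: "sample iOS meaning" },
  android: { 1: "sample Android meaning" },
};

const sharedOptions: PlatformOptions = { logSize: 5, bundleResPath: "sample/path" };
console.log(JSON.stringify(pickPlatformOptions("android", sharedOptions))); // {"logSize":5}
console.log(describeNativeError("ios", 1, sampleTables)); // [ios] 1: sample iOS meaning
```

Logging the platform next to the raw code keeps an error traceable even when the table has no entry for it.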
