# Auth and Token Model

## Token types used by the wrapper

- `jwtToken` in `initSDK`: Meeting SDK JWT, which authorizes the app to use the SDK
- `zoomAccessToken` in `startMeeting`: Zoom Access Key (ZAK) token, which lets a user start a meeting as host
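
Despite its name, `zoomAccessToken` carries a ZAK, so a backend has to obtain one for the host first. A minimal sketch of that step follows. The endpoint URL, the `type=zak` query parameter, the OAuth bearer header, and the `token` response field are assumptions to verify against the Zoom REST API reference; `fetchZak` and `fetchImpl` are hypothetical names.

```javascript
// Server-side only. Hypothetical helper that requests the host's ZAK.
// Assumption: endpoint, query parameter, and response shape are unverified.
const ZAK_URL = "https://api.zoom.us/v2/users/me/token?type=zak";

async function fetchZak(oauthAccessToken, fetchImpl = fetch) {
  // Assumption: the request is authorized with the host's OAuth access token.
  const res = await fetchImpl(ZAK_URL, {
    headers: { Authorization: `Bearer ${oauthAccessToken}` },
  });
  if (!res.ok) {
    throw new Error(`ZAK request failed: HTTP ${res.status}`);
  }
  // Assumption: the ZAK is returned in a `token` field.
  const body = await res.json();
  return body.token;
}
```

In this sketch the OAuth access token stays on the backend, and only the returned ZAK is handed to the app for `startMeeting`.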

## Security model

- Generate tokens server-side only.
- Never ship the SDK secret in the app.
- Keep the JWT short-lived, and issue a fresh one instead of reusing an old token.
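
These rules can be sketched as a small Node.js signer that keeps the secret on the server and stamps each token with a short expiry. The HS256 algorithm, the claim names (`sdkKey`, `mn`, `role`, `iat`, `exp`, `tokenExp`), and the 2-hour lifetime follow the Meeting SDK signature examples; `signSdkJwt` and `encodeSegment` are hypothetical names.

```javascript
// Server-side only: the SDK secret must never reach the app bundle.
const { createHmac } = require("crypto");

// Serialize an object as one base64url-encoded JWT segment.
function encodeSegment(obj) {
  return Buffer.from(JSON.stringify(obj)).toString("base64url");
}

// Hypothetical helper. Times are Unix timestamps in seconds.
// Default lifetime: 7200 seconds (2 hours).
function signSdkJwt(sdkKey, sdkSecret, meetingNumber, role, nowSeconds, ttlSeconds = 7200) {
  // role: 0 = participant, 1 = host
  const header = { alg: "HS256", typ: "JWT" };
  const exp = nowSeconds + ttlSeconds;
  const payload = { sdkKey, mn: meetingNumber, role, iat: nowSeconds, exp, tokenExp: exp };

  // Sign "<header>.<payload>" with HMAC-SHA256, then append the signature.
  const signingInput = `${encodeSegment(header)}.${encodeSegment(payload)}`;
  const signature = createHmac("sha256", sdkSecret)
    .update(signingInput)
    .digest("base64url");
  return `${signingInput}.${signature}`;
}
```

A backend route could call `signSdkJwt(key, secret, meetingNumber, role, Math.floor(Date.now() / 1000))` per request and return only the signed token to the app.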

## Flow guidance

- Participant join: call `initSDK(jwtToken)`, then `joinMeeting(meetingNumber, password)`
- Host start: call `initSDK(jwtToken)`, then `startMeeting(zoomAccessToken=ZAK, meetingNumber)`
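
Both flows share the same first step and differ only in the second call, as in this minimal sketch. It assumes the wrapper methods are async and accept a single options object, which should be checked against the wrapper's actual signatures; `enterMeeting`, `sdk`, `backend`, `getSdkJwt`, and `getZak` are hypothetical names.

```javascript
// Hypothetical helper: `sdk` is the wrapper instance, and `backend` is a
// client for your own server, which issues the tokens.
async function enterMeeting(sdk, backend, { isHost, meetingNumber, password }) {
  // Both flows authorize the SDK first with a server-issued JWT.
  const jwtToken = await backend.getSdkJwt();
  // Assumption: wrapper methods take one options object and return promises.
  await sdk.initSDK({ jwtToken });

  if (isHost) {
    // Host start: the ZAK goes into the `zoomAccessToken` field.
    const zoomAccessToken = await backend.getZak();
    return sdk.startMeeting({ zoomAccessToken, meetingNumber });
  }

  // Participant join: no ZAK is requested.
  return sdk.joinMeeting({ meetingNumber, password });
}
```

Requesting the ZAK only on the host branch keeps that token off participant devices.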
