# High-Level Scenarios

## 1. Mobile attendee app (customer-facing)

- User opens the iOS/Android app and joins meetings from an in-app schedule.
- Backend issues a short-lived Meeting SDK JWT, so the signing secret never ships in the app.
- App calls `joinMeeting` with the meeting number, plus the passcode when the meeting requires one.
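
A minimal sketch of this flow, showing the token fetch and the optional passcode. `initSDK`, `joinMeeting`, and their option field names follow the wrapper's API; the `AttendeeSdk` interface name and `fetchSdkJwt` are stand-ins to map onto the real wrapper and backend.

```typescript
// Subset of the wrapper's API used in this sketch.
interface JoinOptions {
  userName: string;
  meetingNumber: string;
  password?: string;
}

interface AttendeeSdk {
  initSDK(config: { jwtToken?: string }): Promise<boolean>;
  joinMeeting(options: JoinOptions): Promise<number>;
}

interface ScheduledMeeting {
  meetingNumber: string;
  passcode?: string;
}

function buildJoinOptions(meeting: ScheduledMeeting, userName: string): JoinOptions {
  const options: JoinOptions = {
    userName,
    // Assumption: schedule entries may store the number with display spacing.
    meetingNumber: meeting.meetingNumber.replace(/\s+/g, ""),
  };
  // Send the passcode only when the meeting has one.
  if (meeting.passcode) {
    options.password = meeting.passcode;
  }
  return options;
}

async function joinFromSchedule(
  sdk: AttendeeSdk,
  fetchSdkJwt: () => Promise<string>, // hypothetical call to your backend
  meeting: ScheduledMeeting,
  userName: string,
): Promise<number> {
  // Request the short-lived JWT right before it is used.
  const jwt = await fetchSdkJwt();
  await sdk.initSDK({ jwtToken: jwt });
  // Resolves to a numeric status/error code from the native layer.
  return sdk.joinMeeting(buildJoinOptions(meeting, userName));
}
```

Fetching the JWT at join time, rather than caching it at app launch, avoids initializing with a token that has already expired.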

## 2. Mobile host operations app

- Authenticated operator starts scheduled sessions from a mobile device.
- Backend retrieves the host's ZAK (Zoom Access Key) token via Zoom APIs.
- App calls `startMeeting`, passing the ZAK as `zoomAccessToken`.
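
A minimal sketch of the host path, assuming the SDK is already initialized. `startMeeting` and its option field names follow the wrapper's API; the `HostSdk` interface name, `fetchHostZak`, and `operatorSession` are hypothetical.

```typescript
// Subset of the wrapper's API used in this sketch.
interface StartOptions {
  userName: string;
  meetingNumber: string;
  zoomAccessToken: string; // carries the host's ZAK
}

interface HostSdk {
  startMeeting(options: StartOptions): Promise<number>;
}

async function startScheduledSession(
  sdk: HostSdk,
  // Hypothetical backend call: checks the operator's session, returns the ZAK.
  fetchHostZak: (operatorSession: string) => Promise<string>,
  operatorSession: string,
  meetingNumber: string,
  userName: string,
): Promise<number> {
  const zak = await fetchHostZak(operatorSession);
  // Fail before touching the SDK if the backend returned no token.
  if (!zak) {
    throw new Error("Backend returned no ZAK; cannot start as host");
  }
  // Resolves to a numeric status/error code from the native layer.
  return sdk.startMeeting({ userName, meetingNumber, zoomAccessToken: zak });
}
```

The Zoom API credentials stay on the backend; the app holds only its own operator session and the ZAK it was handed for this start.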

## 3. Kiosk-style controlled join flow

- App runs on a device locked to a constrained (kiosk) mode.
- Visible meeting controls are reduced via meeting flags/settings.
- App enforces a deterministic init -> join -> cleanup sequence for every session.
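
One way to enforce that sequence is sketched below: cleanup always runs, and overlapping sessions are rejected. `initSDK`, `joinMeeting`, and `cleanup` follow the wrapper's API; the `KioskSdk` interface name is a placeholder, and `waitForMeetingEnd` is a helper the app supplies itself.

```typescript
// Subset of the wrapper's API used in this sketch.
interface KioskJoinOptions {
  userName: string;
  meetingNumber: string;
}

interface KioskSdk {
  initSDK(config: { jwtToken?: string }): Promise<boolean>;
  joinMeeting(options: KioskJoinOptions): Promise<number>;
  cleanup(): void;
}

function createKioskRunner(
  sdk: KioskSdk,
  waitForMeetingEnd: () => Promise<void>, // the app's own helper
) {
  let busy = false;

  return async function runSession(jwt: string, meetingNumber: string, userName: string): Promise<void> {
    // Reject a second session while one is still in progress.
    if (busy) {
      throw new Error("A session is already running");
    }
    busy = true;
    try {
      await sdk.initSDK({ jwtToken: jwt });
      await sdk.joinMeeting({ userName, meetingNumber });
      await waitForMeetingEnd();
    } finally {
      // Runs on success and on failure of any step above.
      try {
        sdk.cleanup();
      } finally {
        busy = false; // release the kiosk even if cleanup itself fails
      }
    }
  };
}
```

The explicit wait holds cleanup back until the app's helper reports that the session is over.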

## 4. Support/field workforce app

- Agents join support calls and optionally use share/chat controls.
- Settings are tuned separately for each platform (Android/iOS parity is not guaranteed).
- App falls back at runtime when a feature flag is unsupported on the current platform.
