# Lifecycle Workflow

Recommended runtime flow:

1. The app bootstraps and wraps its component tree with `ZoomSDKProvider`.
2. `initSDK` runs once with `jwtToken`, `domain`, and logging options.
3. The app checks `isInitialized()` before any meeting action.
4. The user chooses one entry path:
   - `joinMeeting` (participant)
   - `startMeeting` (host, with a Zoom Access Key, or ZAK)
5. The native Meeting SDK runs the meeting UI and session.
6. The app calls `cleanup()` on shutdown or logout.
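
A minimal sketch of steps 2, 3, 4, and 6, showing one way to enforce that order. The method names and the `jwtToken` and `domain` fields come from the flow above; the return types and the remaining field names (`enableLog`, `meetingNumber`, `password`, `zoomAccessToken`) come from the wrapper API reference and the auth and token model. The `MeetingSdk` interface and the `MeetingLifecycle` class are this example's own helpers.

```typescript
type InitConfig = { jwtToken?: string; domain?: string; enableLog?: boolean };
type JoinConfig = { meetingNumber: string; password: string };
type StartConfig = { meetingNumber: string; zoomAccessToken: string };

interface MeetingSdk {
  initSDK(config: InitConfig): Promise<boolean>;
  isInitialized(): Promise<boolean>;
  joinMeeting(config: JoinConfig): Promise<number>;
  startMeeting(config: StartConfig): Promise<number>;
  cleanup(): void;
}

// The host variant cannot be constructed without a ZAK.
type MeetingRequest =
  | ({ role: "participant" } & JoinConfig)
  | ({ role: "host" } & StartConfig);

// Hypothetical helper, not part of the SDK.
class MeetingLifecycle {
  private readonly sdk: MeetingSdk;
  private initPromise: Promise<boolean> | null = null;

  constructor(sdk: MeetingSdk) {
    this.sdk = sdk;
  }

  // Step 2: repeated callers share a single initSDK call.
  init(config: InitConfig): Promise<boolean> {
    if (this.initPromise === null) {
      this.initPromise = this.sdk.initSDK(config).catch((err: unknown) => {
        this.initPromise = null; // allow a later attempt after a failure
        throw err;
      });
    }
    return this.initPromise;
  }

  // Steps 3 and 4: check initialization, then dispatch by role.
  // Resolves to the numeric status/error code from the native layer.
  async enter(request: MeetingRequest): Promise<number> {
    if (!(await this.sdk.isInitialized())) {
      throw new Error("Meeting SDK is not initialized");
    }
    const { meetingNumber } = request;
    if (request.role === "host") {
      return this.sdk.startMeeting({ meetingNumber, zoomAccessToken: request.zoomAccessToken });
    } else {
      return this.sdk.joinMeeting({ meetingNumber, password: request.password });
    }
  }

  // Step 6: release the SDK and forget the cached initialization.
  shutdown(): void {
    this.sdk.cleanup();
    this.initPromise = null;
  }
}
```

Caching the promise instead of a boolean keeps two concurrent callers from both triggering `initSDK`.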

Each SDK call passes through these layers:

```text
React UI -> ZoomSDKProvider -> JS Wrapper (ZoomSDK.ts)
       -> Native Bridge (RNZoomSDK)
       -> iOS MobileRTC / Android ZoomSDK
```

If initialization or authentication fails, stop and rotate the `jwtToken` before retrying; do not retry with the same token.
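
One way to apply this rule is a bounded retry loop that requests a new token on every attempt. This is a minimal sketch: `initWithFreshToken`, `fetchToken` (assumed to ask your backend for a newly signed token), `init` (assumed to wrap `initSDK` and reject on failure), and the default of two attempts are all hypothetical.

```typescript
// Hypothetical helper, not part of the SDK.
// Resolves with the attempt number that succeeded, or rethrows the last init error.
async function initWithFreshToken(
  fetchToken: () => Promise<string>, // assumption: returns a new token per call
  init: (jwtToken: string) => Promise<void>, // assumption: rejects on failure
  maxAttempts = 2, // assumption: illustrative limit
): Promise<number> {
  let lastError: unknown = new Error("no initialization attempt was made");
  for (let attempt = 1; attempt <= maxAttempts; attempt++) {
    // Fetched inside the loop so each attempt asks for a new token.
    // A fetchToken failure propagates immediately and is not retried.
    const jwtToken = await fetchToken();
    try {
      await init(jwtToken);
      return attempt;
    } catch (err) {
      lastError = err;
    }
  }
  throw lastError;
}
```

The attempt limit matters because a new token cannot fix every failure (a wrong `domain`, for example), so the error should surface to the caller instead of looping.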
