# Join Meeting Pattern

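React hooks such as `useZoom` can only be called from a component or a custom hook, so this snippet wraps the call in one; the name `useJoinMeeting` is hypothetical.

```tsx
import { useZoom } from '@zoom/meetingsdk-react-native';

// Hypothetical custom hook; useZoom() cannot be called at module scope.
export function useJoinMeeting() {
  const zoom = useZoom();

  // Call the returned function from an event handler, such as a button press.
  return async () => {
    await zoom.joinMeeting({
      userName: 'participant-name',
      meetingNumber: '123456789',
      password: 'meeting-password',
      userType: 1,
    });
  };
}
```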

Notes:

- The wrapper's validation requires `meetingNumber` and `userName`.
- `password` is optional in the API signature, but the meeting's settings may still require it.
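
These rules can be checked in the app before calling `joinMeeting`, so the UI can point at the missing field. A minimal sketch, assuming the app already knows whether the meeting needs a password: `JoinParams`, `findMissingJoinFields`, and `passwordRequired` are hypothetical names, and treating whitespace-only values as missing is an assumption, not the wrapper's own validation logic.

```typescript
// Hypothetical type mirroring the fields passed to joinMeeting; not an SDK export.
interface JoinParams {
  userName?: string;
  meetingNumber?: string;
  password?: string;
  userType?: number;
}

// Hypothetical helper: returns the names of required fields that are absent or blank.
// Assumption: passwordRequired comes from the app's own knowledge of the meeting settings.
function findMissingJoinFields(
  params: JoinParams,
  passwordRequired: boolean,
): string[] {
  const required: Array<'meetingNumber' | 'userName' | 'password'> = [
    'meetingNumber',
    'userName',
  ];
  if (passwordRequired) {
    required.push('password');
  }
  // Assumption: whitespace-only strings count as missing.
  return required.filter((field) => !params[field]?.trim());
}

const missing = findMissingJoinFields(
  { userName: 'participant-name', meetingNumber: '123456789' },
  true,
);
// missing is ['password']
```

An empty result only means the fields are present; a wrong password or meeting number would still pass this check.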
