# Provider Hook Pattern

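Use the wrapper context consistently: mount `ZoomSDKProvider` above every component that needs the SDK, and reach the wrapper methods through `useZoom()`. In this sketch, `App` is hypothetical and the `config={{ jwtToken }}` prop shape is an assumption to check against the installed package version.

```tsx
import { ZoomSDKProvider, useZoom } from '@zoom/meetingsdk-react-native';

function MeetingActions() {
  const zoom = useZoom(); // Reads the context supplied by ZoomSDKProvider.
  // Call zoom.joinMeeting / zoom.startMeeting / zoom.cleanup from event handlers.
  return null; // Placeholder: render meeting controls here.
}

// Assumption: the provider takes a `config` prop with `jwtToken`; `App` is hypothetical.
export function App({ jwtToken }: { jwtToken: string }) {
  return <ZoomSDKProvider config={{ jwtToken }}><MeetingActions /></ZoomSDKProvider>;
}
```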

Do not call wrapper methods (`joinMeeting`, `startMeeting`, `cleanup`) until provider initialization is complete.
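
One way to enforce this ordering is a small gate that queues calls until initialization is reported complete. This is a minimal sketch, assuming the app has some signal for "provider initialization finished". `InitGate`, `markReady`, and `run` are hypothetical app-side names, not part of `@zoom/meetingsdk-react-native`.

```typescript
// Hypothetical app-side helper, not part of the Zoom SDK.
class InitGate {
  private ready = false;
  private pending: Array<() => void> = [];

  // Runs the action immediately if ready, otherwise queues it.
  run(action: () => void): void {
    if (this.ready) {
      action();
    } else {
      this.pending.push(action);
    }
  }

  // Assumption: the app calls this once provider initialization has finished.
  // Queued actions run in the order they were added; repeat calls do nothing.
  markReady(): void {
    if (this.ready) return;
    this.ready = true;
    const queued = this.pending;
    this.pending = [];
    queued.forEach((action) => action());
  }
}

// Usage with a stand-in action where zoom.joinMeeting would be called.
const gate = new InitGate();
const calls: string[] = [];
gate.run(() => calls.push('joinMeeting')); // Queued: the gate is not ready yet.
gate.markReady(); // Flushes the queue, so the action runs now.
```

Queuing keeps an early button tap from being lost. Disabling the join and start controls until the same signal fires is a simpler alternative when a deferred call is not wanted.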
