# Setup Guide

## 1. Install package

```bash
npm install @zoom/meetingsdk-react-native
```

## 2. Respect documented support boundaries

- React Native support is currently documented up to version `0.75.4`.
- Expo is currently not supported.
- The documented Android baseline is `minSdkVersion = 26` and `targetSdkVersion = 35`.
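
These boundaries can be checked before a native build. The following is a minimal preflight sketch, not part of the package: `checkSupport` and its helpers are hypothetical names. It assumes `26` is a floor, `35` is an exact target, and the Gradle file sets both values as literal integers.

```typescript
type PackageJson = {
  dependencies?: Record<string, string>;
  devDependencies?: Record<string, string>;
};

// Extracts [major, minor, patch]; range prefixes such as "^" or "~" are ignored.
function parseVersion(spec: string): number[] {
  const m = /(\d+)\.(\d+)\.(\d+)/.exec(spec);
  if (!m) throw new Error(`Unrecognized version: ${spec}`);
  return [Number(m[1]), Number(m[2]), Number(m[3])];
}

// Negative if a < b, zero if equal, positive if a > b.
function compareVersions(a: string, b: string): number {
  const pa = parseVersion(a);
  const pb = parseVersion(b);
  for (let i = 0; i < 3; i++) {
    if (pa[i] !== pb[i]) return pa[i] - pb[i];
  }
  return 0;
}

// Hypothetical helper: returns one message per violated boundary.
function checkSupport(pkg: PackageJson, buildGradle: string): string[] {
  const deps: Record<string, string> = { ...pkg.dependencies, ...pkg.devDependencies };
  const problems: string[] = [];

  const rn = deps['react-native'];
  if (!rn) problems.push('react-native is not declared');
  else if (compareVersions(rn, '0.75.4') > 0) problems.push(`react-native ${rn} is newer than 0.75.4`);

  if ('expo' in deps) problems.push('Expo is not supported');

  // Assumption: values are literal integers, e.g. "minSdkVersion = 26".
  const gradleInt = (key: string): number | undefined => {
    const m = new RegExp(`${key}\\s*=?\\s*(\\d+)`).exec(buildGradle);
    return m ? Number(m[1]) : undefined;
  };

  // Assumption: 26 is a minimum and 35 is an exact target.
  const minSdk = gradleInt('minSdkVersion');
  if (minSdk === undefined || minSdk < 26) problems.push('minSdkVersion should be at least 26');
  if (gradleInt('targetSdkVersion') !== 35) problems.push('targetSdkVersion should be 35');

  return problems;
}
```

Pass in the parsed `package.json` and the text of the Gradle file that sets the SDK levels. Because range prefixes are ignored, the lockfile remains the authority on which React Native version is actually installed.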

## 3. Align platform SDK versions

- This wrapper does not bundle the native iOS/Android Meeting SDK artifacts in every workflow.
- Keep the wrapper and native Meeting SDK versions aligned.
- For wrapper versions older than `6.4.5`, the docs note that you may need to place the native SDK manually.
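
The pre-`6.4.5` rule above can be sketched as a small check. `checkAlignment` is a hypothetical helper.

```typescript
type AlignmentReport = {
  mayNeedManualPlacement: boolean;
};

// Compares dotted versions numerically, one component at a time.
function isOlder(a: string, b: string): boolean {
  const pa = a.split('.').map(Number);
  const pb = b.split('.').map(Number);
  for (let i = 0; i < 3; i++) {
    if (pa[i] !== pb[i]) return pa[i] < pb[i];
  }
  return false;
}

// Hypothetical helper; expects a plain "major.minor.patch" string.
function checkAlignment(wrapper: string): AlignmentReport {
  return {
    // Wrappers older than 6.4.5 may need the native SDK placed by hand.
    mayNeedManualPlacement: isOlder(wrapper, '6.4.5'),
  };
}
```

The comparison is numeric because a plain string comparison would sort `6.4.10` before `6.4.5`.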

## 4. Initialize provider

```tsx
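import React from 'react';
import { ZoomSDKProvider } from '@zoom/meetingsdk-react-native';
import App from './App'; // Assumed path to your root component.

// Wrap the app once at the root so the provider covers the whole tree.
export default function Root() {
  return (
    <ZoomSDKProvider
      config={{
        jwtToken: '<MEETING_SDK_JWT>', // Placeholder: replace with a real Meeting SDK JWT.
        domain: 'zoom.us',
        enableLog: true,
        logSize: 5,
      }}
    >
      <App />
    </ZoomSDKProvider>
  );
}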
```
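
To keep the `<MEETING_SDK_JWT>` placeholder from reaching the provider, the `config` object can be built through a small guard. This is a minimal sketch: `buildZoomConfig`, `ZoomConfigSketch`, and the `debug` flag are hypothetical and only mirror the four fields shown above, not the package's own types.

```typescript
// Hypothetical local type mirroring the fields passed to `config`.
type ZoomConfigSketch = {
  jwtToken: string;
  domain: string;
  enableLog: boolean;
  logSize: number;
};

// A compact signed JWT is three base64url segments separated by dots.
const JWT_SHAPE = /^[\w-]+\.[\w-]+\.[\w-]+$/;

// Hypothetical helper: checks the token's shape only, not its signature or expiry.
function buildZoomConfig(jwtToken: string, debug = false): ZoomConfigSketch {
  if (!JWT_SHAPE.test(jwtToken)) {
    throw new Error('jwtToken does not look like a JWT');
  }
  // Assumption: SDK logging is wanted only in debug builds.
  return { jwtToken, domain: 'zoom.us', enableLog: debug, logSize: 5 };
}
```

Use it as `config={buildZoomConfig(token, true)}`, where `token` comes from your backend so the signing secret never ships inside the app.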

## 5. Platform prerequisites

- Android: add the Zoom Meeting SDK dependency in Gradle and declare the required permissions.
- iOS: make sure the Podfile and framework setup match what the package expects.

See [Android Setup](../references/android-setup.md) and [iOS Setup](../references/ios-setup.md).
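
As a quick check on the Android permission requirement, the sketch below lists permissions missing from a manifest. `missingPermissions` is a hypothetical helper, and the three permissions in `ASSUMED_REQUIRED` are an assumption for audio and video calls; take the real list from Android Setup.

```typescript
// Assumption: illustrative list only, not the SDK's documented requirements.
const ASSUMED_REQUIRED = [
  'android.permission.INTERNET',
  'android.permission.CAMERA',
  'android.permission.RECORD_AUDIO',
];

// Collects android:name values from <uses-permission> tags, skipping XML comments.
function declaredPermissions(manifestXml: string): string[] {
  const active = manifestXml.replace(/<!--[\s\S]*?-->/g, '');
  const pattern = /<uses-permission\b[^>]*android:name="([^"]+)"/g;
  const found: string[] = [];
  let match: RegExpExecArray | null;
  while ((match = pattern.exec(active)) !== null) found.push(match[1]);
  return found;
}

// Hypothetical helper: returns required permissions the manifest does not declare.
function missingPermissions(manifestXml: string, required: string[] = ASSUMED_REQUIRED): string[] {
  const declared = declaredPermissions(manifestXml);
  return required.filter((name) => declared.indexOf(name) === -1);
}
```

Run it against the merged manifest, since library dependencies can contribute their own permissions. Camera and microphone access also need a runtime grant from the user, which this check does not cover.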
