# Start Meeting Pattern

```tsx
import { useZoom } from '@zoom/meetingsdk-react-native';

const zoom = useZoom();

await zoom.startMeeting({
  userName: 'host-name',
  meetingNumber: '123456789',
  zoomAccessToken: '<ZAK>',
});
```

Notes:

- The wrapper's validation requires `zoomAccessToken` when starting a meeting as host.
- A missing or expired ZAK causes the call to return a native start failure code.
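
A minimal sketch of how a caller might act on these notes: reject an empty ZAK before calling the SDK, then report any native failure code. `startMeeting` returns a numeric status/error code from the native layer; the caller passes in `isSuccess` to say which codes count as success. `MeetingStarter`, `StartResult`, `hasZak`, `toStartResult`, `isSuccess`, and `startAsHost` are hypothetical names, not part of the SDK.

```typescript
// Field names match the `startMeeting` call in this pattern.
interface StartMeetingConfig {
  userName: string;
  meetingNumber: string;
  zoomAccessToken: string;
}

// Hypothetical stand-in for the object returned by `useZoom()`.
// `startMeeting` returns a numeric status/error code from the native layer.
interface MeetingStarter {
  startMeeting(config: StartMeetingConfig): Promise<number>;
}

// Hypothetical result type that separates local and native failures.
type StartResult =
  | { ok: true }
  | { ok: false; reason: 'missing-zak' }
  | { ok: false; reason: 'native-failure'; code: number };

// Hypothetical helper: true when the token has non-whitespace content.
// It cannot detect an expired token.
function hasZak(config: StartMeetingConfig): boolean {
  return config.zoomAccessToken.trim().length > 0;
}

// Hypothetical helper: maps a native status code to a result,
// keeping the raw code so it can be logged.
function toStartResult(
  code: number,
  isSuccess: (code: number) => boolean,
): StartResult {
  return isSuccess(code)
    ? { ok: true }
    : { ok: false, reason: 'native-failure', code };
}

// Hypothetical helper: skips the SDK call entirely when the ZAK is empty.
async function startAsHost(
  zoom: MeetingStarter,
  config: StartMeetingConfig,
  isSuccess: (code: number) => boolean,
): Promise<StartResult> {
  if (!hasZak(config)) {
    return { ok: false, reason: 'missing-zak' };
  }
  return toStartResult(await zoom.startMeeting(config), isSuccess);
}
```

The local check only catches an empty token. An expired ZAK still reaches the native layer, so one reasonable response to `native-failure` is to log the code and fetch a fresh ZAK before retrying.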
