# Android Setup Notes

Representative dependency declaration, taken from the example in the SDK package:

```gradle
// Zoom Meeting SDK for Android; place inside a module-level dependencies { } block
implementation('us.zoom.meetingsdk:zoomsdk:6.7.2')
```

Other observed setup details:

- The sample targets JVM 17 for both Java and Kotlin.
- The wrapper maps many of the `JoinMeetingOptions` / `StartMeetingOptions` flags.
- The native bridge consumes the `language` setting during `updateMeetingSetting`.
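
The Java/Kotlin 17 target above can be sketched as the following module-level configuration. This is a minimal sketch, not a copy of the sample's build file. It assumes a Groovy `build.gradle` with the Android and Kotlin Android plugins already applied, and a Kotlin plugin version that still supports the `kotlinOptions` block.

```gradle
// Assumption: module-level build.gradle with the Android and Kotlin Android plugins applied
android {
    compileOptions {
        // Java language level and bytecode target
        sourceCompatibility JavaVersion.VERSION_17
        targetCompatibility JavaVersion.VERSION_17
    }
    // Assumption: this Kotlin plugin version still supports kotlinOptions
    kotlinOptions {
        // Kotlin bytecode target, kept equal to the Java target
        jvmTarget = '17'
    }
}
```

Keep the two targets equal, because the Kotlin Gradle plugin validates them against each other and can fail the build on a mismatch. Newer Kotlin plugin versions favor the `compilerOptions` DSL over `kotlinOptions`.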

Always verify these versions and settings against the compatibility matrix for your app's React Native, Gradle, and Kotlin versions.
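
One way to collect the values for that check is a small Gradle task, sketched here under a few assumptions. The task name `printToolchainVersions` is hypothetical, and the `kotlinVersion` property exists only if your root project defines it.

```gradle
// Hypothetical helper task for the root build.gradle
tasks.register('printToolchainVersions') {
    // Read the values at configuration time so the task action does not touch the project
    def gradleVer = gradle.gradleVersion
    def jdkVer = JavaVersion.current().toString()
    // Assumption: the root project may define a kotlinVersion property
    def kotlinVer = rootProject.findProperty('kotlinVersion') ?: 'not set'

    doLast {
        println "Gradle: ${gradleVer}"
        println "JDK running Gradle: ${jdkVer}"
        println "kotlinVersion property: ${kotlinVer}"
    }
}
```

Run it with `./gradlew printToolchainVersions`. To see which SDK version the build actually resolves, use Gradle's built-in report, assuming a module named `app` with a `release` variant: `./gradlew :app:dependencyInsight --dependency us.zoom.meetingsdk:zoomsdk --configuration releaseRuntimeClasspath`.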
