# iOS Setup Notes

Observed in the package's sample project:

- The Podfile includes the React Native integration and the required permissions pods.
- The wrapper supports these optional init fields:
  - `bundleResPath`
  - `appGroupId`
  - `replaykitBundleIdentifier`

`bundleResPath` is relevant when using a custom resource path; `appGroupId` and `replaykitBundleIdentifier` are relevant for screen-share setups.
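
A minimal sketch of collecting these optional fields before passing them to the wrapper's init config. The three field names come from the sample project, and the string types come from the wrapper API reference. The `IosInitFields` interface, the `buildIosInitFields` helper, and the example identifiers are for illustration.

```typescript
// Hypothetical shape: field names are from the notes, string types are from the wrapper API reference.
interface IosInitFields {
  bundleResPath?: string;
  appGroupId?: string;
  replaykitBundleIdentifier?: string;
}

// Hypothetical helper: returns only the fields that have a non-empty value.
function buildIosInitFields(input: IosInitFields): IosInitFields {
  const { bundleResPath, appGroupId, replaykitBundleIdentifier } = input;

  const fields: IosInitFields = {};
  if (bundleResPath) {
    fields.bundleResPath = bundleResPath;
  }
  if (appGroupId) {
    fields.appGroupId = appGroupId;
  }
  if (replaykitBundleIdentifier) {
    fields.replaykitBundleIdentifier = replaykitBundleIdentifier;
  }
  return fields;
}

// Placeholder identifiers: replace with the values from your Xcode project.
const screenShareFields = buildIosInitFields({
  appGroupId: "group.com.example.meetingapp",
  replaykitBundleIdentifier: "com.example.meetingapp.ScreenShare",
});
console.log(screenShareFields);
```

Leaving unused keys out avoids passing empty strings through to the native layer.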

Confirm that the iOS deployment target and Podfile settings match what your React Native version requires.
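
One way to script the deployment-target part of that check, sketched under the assumption that the Podfile declares a literal version such as `platform :ios, '15.1'`. The `readIosTarget` and `meetsMinimum` helpers are hypothetical, and both version numbers are placeholders rather than documented requirements.

```typescript
// Hypothetical helper: extracts a literal version from a `platform :ios, 'X.Y'` line.
// Returns null when no such line exists (for example, when the version is computed).
function readIosTarget(podfile: string): string | null {
  const match = podfile.match(/^\s*platform\s+:ios\s*,\s*['"](\d+(?:\.\d+)*)['"]/m);
  return match ? match[1] : null;
}

// Hypothetical helper: compares dotted versions numerically, one part at a time,
// treating missing parts as 0.
function meetsMinimum(target: string, minimum: string): boolean {
  const a = target.split(".").map(Number);
  const b = minimum.split(".").map(Number);
  for (let i = 0; i < Math.max(a.length, b.length); i++) {
    const diff = (a[i] ?? 0) - (b[i] ?? 0);
    if (diff !== 0) {
      return diff > 0;
    }
  }
  return true;
}

// Placeholder inputs: use your real Podfile text and your React Native version's minimum.
const podfileText = "platform :ios, '15.1'\n";
const requiredMinimum = "13.4";

const iosTarget = readIosTarget(podfileText);
const targetOk = iosTarget !== null && meetsMinimum(iosTarget, requiredMinimum);
console.log({ iosTarget, targetOk });
```

Comparing parts as numbers matters because a plain string comparison sorts `"9.0"` after `"13.4"`. A `null` target means the value needs to be checked by hand.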
