# Native Bridge Notes

## Android bridge

- Uses `ZoomSDK.initialize(...)` with `wrapperType = 2`.
- `joinMeeting` and `startMeeting` resolve with numeric result codes.
- Exposes lifecycle hooks, but the bridge's event emitter list is currently empty.
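
Because these calls resolve with a number, a resolved promise may still carry a failure code. A minimal sketch of checking that code, assuming `0` means success (confirm against the SDK's error-code constants); `assertAndroidSuccess` and `MeetingCommandError` are hypothetical app-level names, not part of the wrapper:

```typescript
// Assumption: 0 is the success code. Verify against the SDK's constants.
const ANDROID_SUCCESS_CODE = 0;

// Hypothetical error type that keeps the native result code for logging or UI.
class MeetingCommandError extends Error {
  readonly code: number;

  constructor(command: string, code: number) {
    super(`${command} failed with result code ${code}`);
    this.name = "MeetingCommandError";
    this.code = code;
  }
}

// Hypothetical helper: throws when the resolved code is not the success code.
function assertAndroidSuccess(
  command: "joinMeeting" | "startMeeting",
  code: number,
): void {
  if (code !== ANDROID_SUCCESS_CODE) {
    throw new MeetingCommandError(command, code);
  }
}
```

Calling it on the awaited value turns a failure code into an exception, so an ordinary `try`/`catch` can handle it.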

## iOS bridge

- Initializes `MobileRTC` and the auth service (`sdkAuth` with a JWT).
- `joinMeeting` and `startMeeting` call native meeting service methods, then resolve or reject their promises.
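
One way to consume these promises is to fold both outcomes into a single value the app can branch on. A minimal sketch; `runMeetingCommand` and `CommandResult` are hypothetical names, and the resolved value is typed as `number` because `joinMeeting` and `startMeeting` return numeric status/error codes from the native layer:

```typescript
// Hypothetical result type covering both promise outcomes.
type CommandResult =
  | { status: "resolved"; value: number }
  | { status: "failed"; message: string };

// Hypothetical helper. A resolved value is a status/error code that still needs checking.
async function runMeetingCommand(
  command: () => Promise<number>,
): Promise<CommandResult> {
  try {
    const value = await command();
    return { status: "resolved", value };
  } catch (error) {
    // A rejection is not guaranteed to be an Error, so fall back to String().
    const message = error instanceof Error ? error.message : String(error);
    return { status: "failed", message };
  }
}
```

Pass the bridge call as a function, for example `runMeetingCommand(() => bridge.joinMeeting(config))`, where `bridge` and `config` are placeholders. `value` holds the numeric status/error code and still needs its own check.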

## Practical implication

The wrapper currently behaves as a command-based API and exposes few events across platforms. Build app-level state handling around command results and native UI transitions rather than around bridge events.
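
A minimal sketch of that state handling as a reducer. All state and action names are hypothetical. It assumes a successful command brings up the native meeting UI, and that the app has its own way to detect that UI closing (`nativeUiClosed`):

```typescript
// Hypothetical app-level states; the wrapper does not define these.
type MeetingState =
  | { phase: "idle" }
  | { phase: "pending" }
  | { phase: "nativeUiActive" }
  | { phase: "failed"; reason: string };

// Hypothetical actions, dispatched by the app around join/start calls.
type MeetingAction =
  | { type: "commandSent" }
  | { type: "commandSucceeded" }
  | { type: "commandFailed"; reason: string }
  | { type: "nativeUiClosed" }; // Assumption: the app detects this itself.

function meetingReducer(
  state: MeetingState,
  action: MeetingAction,
): MeetingState {
  switch (action.type) {
    case "commandSent":
      // Only start from idle or failed; a duplicate send leaves state unchanged.
      return state.phase === "idle" || state.phase === "failed"
        ? { phase: "pending" }
        : state;
    case "commandSucceeded":
      // Assumption: success means the native meeting UI takes over.
      return state.phase === "pending" ? { phase: "nativeUiActive" } : state;
    case "commandFailed":
      return state.phase === "pending"
        ? { phase: "failed", reason: action.reason }
        : state;
    case "nativeUiClosed":
      return state.phase === "nativeUiActive" ? { phase: "idle" } : state;
  }
}
```

The reducer is a pure function, so it fits React's `useReducer` and can be tested without the native bridge. Actions that do not apply to the current phase are ignored, which keeps a late command result from overwriting newer state.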
