# Official Sources

Primary sources used for this skill:

- Zoom docs (React Native Meeting SDK): https://developers.zoom.us/docs/meeting-sdk/react-native/
- Zoom reference (React Native modules): https://marketplacefront.zoom.us/sdk/meeting/reactnative/modules.html
- Zoom Meeting SDK React Native package 6.7.2 (analyzed from a local archive)
- Crawled snapshots of the Zoom docs, stored under `skills/raw-docs/developers.zoom.us/docs/meeting-sdk/react-native/`
- Crawled snapshots of the Zoom reference, stored under `skills/raw-docs/marketplacefront.zoom.us/sdk/meeting-sdk/reactnative/`

Related sources:

- Meeting SDK auth docs: https://developers.zoom.us/docs/meeting-sdk/auth/
- React Native quickstart repo: https://github.com/zoom/MeetingSDK-ReactNative-Quickstart
