# Wrapper API Reference (React Native package)

## Init config

- `jwtToken?: string`
- `domain?: string`
- `enableLog?: boolean`
- `logSize?: number` (Android only)
- `bundleResPath?: string` (iOS only)
- `appGroupId?: string` (iOS only)
- `replaykitBundleIdentifier?: string` (iOS only)
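
Some of these fields apply to a single platform, so a shared codebase may want to pass each platform only its own fields. A minimal sketch, assuming the platform labels above are exclusive; `InitConfig`, `TargetOS`, and `forPlatform` are hypothetical local names, not package exports:

```typescript
// Hypothetical local mirror of the init fields listed above.
type InitConfig = {
  jwtToken?: string;
  domain?: string;
  enableLog?: boolean;
  logSize?: number; // Android
  bundleResPath?: string; // iOS
  appGroupId?: string; // iOS
  replaykitBundleIdentifier?: string; // iOS
};

type TargetOS = "android" | "ios";

// Assumption: fields labeled for one platform are not needed on the other.
const ANDROID_KEYS: ReadonlyArray<keyof InitConfig> = ["logSize"];
const IOS_KEYS: ReadonlyArray<keyof InitConfig> = [
  "bundleResPath",
  "appGroupId",
  "replaykitBundleIdentifier",
];

// Hypothetical helper: returns a copy without the other platform's fields.
function forPlatform(config: InitConfig, os: TargetOS): InitConfig {
  const result: InitConfig = { ...config };
  const dropped = os === "android" ? IOS_KEYS : ANDROID_KEYS;
  for (const key of dropped) {
    delete result[key];
  }
  return result;
}
```

In an app, `os` can come from React Native's `Platform.OS`, narrowed to these two values.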

## Methods

- `initSDK(config): Promise<boolean>`
- `isInitialized(): Promise<boolean>`
- `joinMeeting(config): Promise<number>`
- `startMeeting(config): Promise<number>`
- `updateMeetingSetting(config): void`
- `cleanup(): void`
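
One plausible way to order these calls is to check `isInitialized()`, call `initSDK` only when needed, and then join. A minimal sketch; `MeetingWrapper`, `LooseConfig`, `ensureInitialized`, and `initAndJoin` are hypothetical names, and the interface only restates the signatures above:

```typescript
// Hypothetical placeholder: the concrete config types are not spelled out here.
type LooseConfig = Record<string, unknown>;

// Hypothetical interface restating the listed method signatures.
interface MeetingWrapper {
  initSDK(config: LooseConfig): Promise<boolean>;
  isInitialized(): Promise<boolean>;
  joinMeeting(config: LooseConfig): Promise<number>;
  startMeeting(config: LooseConfig): Promise<number>;
  updateMeetingSetting(config: LooseConfig): void;
  cleanup(): void;
}

// Hypothetical helper: skips initSDK when the SDK is already initialized.
async function ensureInitialized(
  sdk: MeetingWrapper,
  initConfig: LooseConfig,
): Promise<void> {
  if (await sdk.isInitialized()) {
    return;
  }
  await sdk.initSDK(initConfig);
}

// Hypothetical helper: returns the numeric result of joinMeeting unchanged.
async function initAndJoin(
  sdk: MeetingWrapper,
  initConfig: LooseConfig,
  joinConfig: LooseConfig,
): Promise<number> {
  await ensureInitialized(sdk, initConfig);
  return sdk.joinMeeting(joinConfig);
}
```

The sketch leaves the numeric result for the caller to interpret. It also omits `cleanup()`, which belongs in teardown (app shutdown or logout) rather than right after a join.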

## Join config highlights

- Required: `userName`, `meetingNumber`
- Optional: `password`, `zoomAccessToken`, `vanityID`, `webinarToken`, `joinToken`, `appPrivilegeToken`
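
Checking the two required fields before calling `joinMeeting` catches blank form input early. A minimal sketch, assuming every field is a string; `JoinConfig` and `missingJoinFields` are hypothetical local names:

```typescript
// Hypothetical local type. Assumption: all fields are strings.
type JoinConfig = {
  userName: string;
  meetingNumber: string;
  password?: string;
  zoomAccessToken?: string;
  vanityID?: string;
  webinarToken?: string;
  joinToken?: string;
  appPrivilegeToken?: string;
};

const REQUIRED_JOIN_KEYS: ReadonlyArray<keyof JoinConfig> = [
  "userName",
  "meetingNumber",
];

// Hypothetical helper: lists required fields that are absent or blank.
function missingJoinFields(
  config: Partial<JoinConfig>,
): Array<keyof JoinConfig> {
  return REQUIRED_JOIN_KEYS.filter((key) => {
    const value = config[key];
    return value === undefined || value.trim() === "";
  });
}
```

An empty result means both required fields are filled in; it does not show that the meeting number itself is valid.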

## Start config highlights

- Required: `userName`, `zoomAccessToken`
- Optional: `meetingNumber`, `vanityID`, `inviteContactId`
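
Unlike joining, starting requires `zoomAccessToken`, so the token must be available before `startMeeting` is called. A minimal sketch, assuming all fields are strings and the token comes from a function the app supplies (for example, a call to its own backend); `StartConfig`, `StartExtras`, `buildStartConfig`, and `getToken` are hypothetical names:

```typescript
// Hypothetical local type. Assumption: all fields are strings.
type StartConfig = {
  userName: string;
  zoomAccessToken: string;
  meetingNumber?: string;
  vanityID?: string;
  inviteContactId?: string;
};

// Hypothetical alias covering only the optional fields.
type StartExtras = Omit<StartConfig, "userName" | "zoomAccessToken">;

// Hypothetical helper. Assumption: getToken is provided by the app.
async function buildStartConfig(
  userName: string,
  getToken: () => Promise<string>,
  extras: StartExtras = {},
): Promise<StartConfig> {
  const zoomAccessToken = await getToken();
  if (zoomAccessToken === "") {
    throw new Error("zoomAccessToken is required to start a meeting");
  }
  // Required fields come last so the spread cannot overwrite them.
  return { ...extras, userName, zoomAccessToken };
}
```

Taking `getToken` as a parameter keeps token retrieval separate from config assembly and makes the helper easy to test with a stub.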
