# Common Issues

## `joinMeeting` fails immediately

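- Validate the meeting number format and the password.
- Confirm SDK initialization succeeded before calling `joinMeeting`.
- Check that the current time falls inside the JWT's validity window (the token has not expired and the device clock is accurate).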
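
These checks can run as a local preflight before the SDK call. Here is a minimal sketch. `joinPreflight`, `readJwtTimes`, and `JoinInput` are hypothetical app-side helpers, not SDK APIs. It assumes meeting numbers are 9 to 11 digits, the JWT carries the standard `iat` and `exp` claims (seconds since the epoch), and the runtime provides `atob`.

```typescript
// Hypothetical input shape; not an SDK type.
interface JoinInput {
  meetingNumber: string;
  password: string;
  sdkInitialized: boolean;
  jwt: string;
}

// Hypothetical helper: decodes the JWT payload WITHOUT verifying the signature.
function readJwtTimes(jwt: string): { iat?: unknown; exp?: unknown } | null {
  const parts = jwt.split(".");
  if (parts.length !== 3) return null;
  // Convert base64url to base64 and restore padding.
  let base64 = parts[1].replace(/-/g, "+").replace(/_/g, "/");
  while (base64.length % 4 !== 0) base64 += "=";
  try {
    // Assumption: atob exists in this runtime (polyfill it otherwise).
    return JSON.parse(atob(base64));
  } catch {
    return null;
  }
}

// Hypothetical helper: returns a list of problems; empty means none were found.
function joinPreflight(input: JoinInput, nowSec: number): string[] {
  const problems: string[] = [];
  if (!input.sdkInitialized) problems.push("SDK is not initialized");

  // Assumption: a meeting number is 9 to 11 digits with no spaces or dashes.
  if (!/^\d{9,11}$/.test(input.meetingNumber)) {
    problems.push("invalid meeting number format");
  }
  // Only the server knows the real password; this catches copy/paste whitespace.
  if (input.password !== input.password.trim()) {
    problems.push("password has leading or trailing whitespace");
  }

  const claims = readJwtTimes(input.jwt);
  if (!claims || typeof claims.exp !== "number") {
    problems.push("JWT is malformed or has no exp claim");
  } else if (nowSec >= claims.exp) {
    problems.push("JWT has expired");
  } else if (typeof claims.iat === "number" && nowSec < claims.iat) {
    problems.push("JWT iat is in the future (check clock skew)");
  }
  return problems;
}
```

Call it with `Math.floor(Date.now() / 1000)` as `nowSec` and log the result. An empty list does not guarantee a successful join, since the signature and password are not verified locally.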

## `startMeeting` fails

- Verify that `zoomAccessToken` (the Zoom Access Key, or ZAK) is present and has not expired.
- Ensure the ZAK was issued for the host account that owns the meeting.
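
One way to catch both problems early is to keep metadata alongside the token. This sketch assumes your backend returns the ZAK together with its expiry and the user it was issued for; `ZakRecord`, its `expiresAtSec` and `issuedForUserId` fields, `checkZak`, and the 30 second margin are hypothetical, and the token itself is treated as opaque.

```typescript
// Hypothetical record supplied by your backend; not an SDK type.
interface ZakRecord {
  zoomAccessToken?: string;
  expiresAtSec: number; // Assumption: expiry in seconds since the epoch.
  issuedForUserId: string; // Assumption: the user the ZAK was requested for.
}

// Hypothetical helper: returns the first problem found, or null.
function checkZak(
  zak: ZakRecord,
  meetingHostUserId: string,
  nowSec: number,
  marginSec = 30, // Arbitrary buffer so the token does not expire mid-call.
): string | null {
  if (!zak.zoomAccessToken) return "ZAK is missing";
  if (nowSec + marginSec >= zak.expiresAtSec) return "ZAK is expired or about to expire";
  if (zak.issuedForUserId !== meetingHostUserId) return "ZAK user is not the meeting host";
  return null;
}
```

If the check reports an expired token, fetch a fresh ZAK before calling `startMeeting`. The strict user comparison may be too narrow if your meetings can also be started by alternative hosts.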

## Provider/hook misuse

- Ensure every component that calls `useZoom()` is rendered inside `ZoomSDKProvider`.

## iOS-specific init issues

- Set the optional fields (`bundleResPath`, `appGroupId`, `replaykitBundleIdentifier`) only when needed, and confirm that each value you set is correct.
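
To avoid passing blank placeholders, the optional fields can be filtered before they reach the init config. Here is a minimal sketch. `pickIosFields` is a hypothetical helper, and it assumes all three fields are strings and that `appGroupId` holds an iOS App Group identifier with the `group.` prefix.

```typescript
// Assumption: all three optional fields are strings.
interface IosOptionalFields {
  bundleResPath?: string;
  appGroupId?: string;
  replaykitBundleIdentifier?: string;
}

// Hypothetical helper: keeps only non-blank fields, and only on iOS.
function pickIosFields(platform: string, fields: IosOptionalFields): IosOptionalFields {
  if (platform !== "ios") return {};

  const keys: (keyof IosOptionalFields)[] = [
    "bundleResPath",
    "appGroupId",
    "replaykitBundleIdentifier",
  ];
  const result: IosOptionalFields = {};
  for (const key of keys) {
    const value = fields[key]?.trim();
    if (value) result[key] = value; // Skip undefined and blank values.
  }

  // Assumption: appGroupId is an iOS App Group identifier ("group." prefix).
  if (result.appGroupId && !/^group\./.test(result.appGroupId)) {
    throw new Error('appGroupId should start with "group."');
  }
  return result;
}
```

Pass React Native's `Platform.OS` as `platform` and spread the result into your init config. The helper checks only the shape of the values, so still compare them against your Xcode project settings.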

## Android language crash risk

- Avoid passing partial or invalid language values to `updateMeetingSetting`; on Android they can crash the app.
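
An allowlist keeps unknown values away from the native layer. The setting key is `language`, and on Android a missing or invalid value can crash or throw; `SUPPORTED_LANGUAGES` and `safeLanguageSetting` are hypothetical, so fill the list with values you have confirmed for your SDK version.

```typescript
// Hypothetical allowlist; replace the placeholders with values you have confirmed.
const SUPPORTED_LANGUAGES: string[] = ["<language-1>", "<language-2>", "<language-3>"];

// Hypothetical helper: sets the `language` key only to allowlisted values.
function safeLanguageSetting(language: unknown): { language: string } {
  if (typeof language === "string" && SUPPORTED_LANGUAGES.indexOf(language) !== -1) {
    return { language };
  }
  return { language: SUPPORTED_LANGUAGES[0] }; // Fall back to a confirmed value for missing, partial or unknown values.
}
```

Spread the result into the settings object you pass to `updateMeetingSetting`, for example `{ ...otherSettings, ...safeLanguageSetting(userLanguage) }`, where both variables are placeholders for your own values.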
