# Deprecation and Contradiction Notes

Issues observed while analyzing the package and source artifacts:

1. Reference URL naming inconsistency
- The package README points to `react-native/annotated.html` for the full API list, while the current typed reference entry point is `modules.html`.
- Treat this as a documentation routing inconsistency across versions.

2. Meeting SDK vs Video SDK wording inconsistency in docs
- The crawled React Native docs state that the Meeting SDK wrapper is based on the native Video SDK version.
- Treat this as a likely wording error in the docs; align the implementation with the Meeting SDK package/version compatibility docs.

3. Example UX vs API shape mismatch
- The example UI prompts "Password Optional", but the example code prevents joining when the password is empty.
- The wrapper type marks `password` as optional; whether one is needed at runtime depends on the meeting configuration.

4. Android bridge fragility
- `updateMeetingSetting` reads `config.getString("language")` and splits the result without a robust null check.
- A missing or invalid `language` value can therefore throw an exception or crash the app.

5. Event model limitations
- The Android bridge includes event emitter plumbing, but its set of supported events is empty.
- Do not assume parity with native event coverage unless you extend the bridge yourself.

6. Version/toolchain caveat in demo docs
- The demo notes include version-conditional setup (for example, artifact handling before `6.4.5`) and a non-Expo limitation.
- Keep integration guides scoped to a specific version to avoid false assumptions during upgrades.
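
For item 3, a minimal sketch of keeping the UI consistent with an optional `password`: omit the field when the input is empty instead of blocking the join. `meetingNumber`, `userName`, and the optional `password` are fields that the wrapper's `joinMeeting` takes (`meetingNumber` and `userName` are required by wrapper validation); `JoinConfig` and `buildJoinConfig` are hypothetical names, so check the shape against the wrapper's actual types.

```typescript
// Hypothetical type name; the fields are ones that the wrapper's `joinMeeting` takes.
interface JoinConfig {
  meetingNumber: string;
  userName: string;
  password?: string;
}

// Hypothetical helper: requires a meeting number, treats the password as optional.
function buildJoinConfig(
  meetingNumber: string,
  userName: string,
  passwordInput: string,
): JoinConfig {
  const trimmedNumber = meetingNumber.trim();
  if (trimmedNumber === "") {
    throw new Error("Meeting number is required");
  }
  const config: JoinConfig = { meetingNumber: trimmedNumber, userName };
  // Leave `password` unset when empty; the meeting configuration decides if it is needed.
  if (passwordInput !== "") {
    config.password = passwordInput;
  }
  return config;
}
```

With this shape, a password-protected meeting may still reject the join at runtime, so the caller should handle that failure and prompt again.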
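
For item 5, a sketch of subscribing only to events the bridge is known to support, so that missing coverage is detected explicitly instead of leaving a listener that never fires. `BridgeEmitter`, `subscribeIfSupported`, and the app-maintained list of supported events are all hypothetical and are not part of the wrapper's API.

```typescript
type BridgeListener = (payload: unknown) => void;

// Hypothetical minimal emitter interface, not the wrapper's real API.
interface BridgeEmitter {
  addListener(eventName: string, listener: BridgeListener): void;
}

// Hypothetical helper: returns false, without subscribing, for unsupported events.
function subscribeIfSupported(
  emitter: BridgeEmitter,
  supportedEvents: readonly string[],
  eventName: string,
  listener: BridgeListener,
): boolean {
  if (supportedEvents.indexOf(eventName) === -1) {
    return false;
  }
  emitter.addListener(eventName, listener);
  return true;
}
```

With an empty supported set, as observed on Android, every call returns `false`, which tells the app to use a fallback path until the bridge is extended.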
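
For item 6, a small sketch of gating setup steps on the `6.4.5` boundary with a numeric, component-wise version comparison. It assumes plain `major.minor.patch` strings with no pre-release suffix; `parseVersion`, `isOlderThan`, and the sample versions other than `6.4.5` are hypothetical.

```typescript
// Hypothetical helper. Assumption: versions are plain "major.minor.patch" strings.
function parseVersion(version: string): [number, number, number] {
  const match = /^(\d+)\.(\d+)\.(\d+)$/.exec(version);
  if (!match) {
    throw new Error(`Unsupported version format: ${version}`);
  }
  return [Number(match[1]), Number(match[2]), Number(match[3])];
}

// Hypothetical helper: true when `version` is strictly older than `threshold`.
function isOlderThan(version: string, threshold: string): boolean {
  const current = parseVersion(version);
  const limit = parseVersion(threshold);
  for (let i = 0; i < 3; i++) {
    if (current[i] !== limit[i]) {
      return current[i] < limit[i];
    }
  }
  return false;
}

console.log(isOlderThan("6.4.0", "6.4.5")); // true
console.log(isOlderThan("6.10.0", "6.4.5")); // false
```

Comparing components as numbers matters here: a plain string comparison would wrongly sort `6.10.0` before `6.4.5`.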
