# Version Drift Guidance

Because both the React Native wrapper and the native SDKs change between releases:

- Reconfirm option names on each wrapper upgrade.
- Treat returned numeric meeting codes as versioned behavior: do not assume a code keeps its meaning across releases.
- Re-test both the join and host-start flows after every SDK version bump.
- Validate platform-specific flags separately on Android and iOS.
- Reconfirm the supported React Native version range and the Expo support status.
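
One way to treat numeric meeting codes as versioned behavior is to interpret them only through a table keyed by platform and wrapper version. A minimal sketch, assuming hypothetical names (`classifyMeetingCode`, `VERIFIED_CODES`, the outcome labels) and placeholder versions and code values that are not taken from the SDK:

```typescript
type SdkPlatform = "android" | "ios";

// Hypothetical app-level labels, not SDK names.
type MeetingOutcome = "success" | "failure" | "unverified";

type CodeTable = Partial<Record<number, MeetingOutcome>>;

// Assumption: versions and code values here are placeholders. Fill in only
// the values you have confirmed for the exact version you ship.
const VERIFIED_CODES: Partial<Record<string, CodeTable>> = {
  "android@1.0.0": { 0: "success", 1: "failure" },
  "ios@1.0.0": { 0: "success" },
};

// Hypothetical helper: an unlisted platform, version, or code is "unverified".
function classifyMeetingCode(
  platform: SdkPlatform,
  wrapperVersion: string,
  code: number
): MeetingOutcome {
  const table = VERIFIED_CODES[`${platform}@${wrapperVersion}`];
  return table?.[code] ?? "unverified";
}
```

With this layout, an upgrade maps every code to `"unverified"` until someone adds a table for the new version, so a stale interpretation is not carried forward silently.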

Upgrade checklist:

1. Compare the API types in `src/native/ZoomSDK.ts` between the old and new versions.
2. Compare the option mapping in Android `RNZoomSDKModule.java` between versions.
3. Compare the auth, join, and start implementations in iOS `RNZoomSDK.m` between versions.
4. Re-run the smoke tests: init -> isInitialized -> join/start -> cleanup.
5. Re-validate the Android and iOS setup requirements against the docs (permissions, min/target SDK, CocoaPods/Gradle notes).
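
The smoke-test sequence in step 4 can be sketched as a single function. `MeetingSdkAdapter` and `runSmokeTest` are hypothetical: the interface is an app-side adapter whose method names mirror the checklist, and its signatures are assumptions rather than the wrapper's real API.

```typescript
// Hypothetical adapter (assumption): implement each method by calling the
// wrapper's actual API, with credentials and options supplied by the app.
interface MeetingSdkAdapter {
  init(): Promise<void>;
  isInitialized(): Promise<boolean>;
  join(): Promise<number>; // assumed to resolve to a numeric meeting code
  start(): Promise<number>; // host-start flow, same assumption
  cleanup(): Promise<void>;
}

type Flow = "join" | "start";

// Hypothetical helper: init -> isInitialized -> join/start -> cleanup.
async function runSmokeTest(sdk: MeetingSdkAdapter, flow: Flow): Promise<number> {
  await sdk.init();
  try {
    if (!(await sdk.isInitialized())) {
      throw new Error("init resolved but isInitialized returned false");
    }
    // Return the raw code so it can be checked against the version under test.
    return await sdk[flow]();
  } finally {
    // Once init has resolved, cleanup runs even if a later step throws.
    await sdk.cleanup();
  }
}
```

Run it once with `"join"` and once with `"start"` on each platform. Keeping wrapper calls behind an adapter confines renamed options or methods to one file when versions drift.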
