# AI Companion in Meeting SDK

Control AI Companion features in embedded Zoom meetings.

## Overview

The native Meeting SDKs provide an AI Companion controller (`InMeetingAICompanionController` on Android; the class name differs per platform). Use it to check whether AI Companion is enabled for a meeting and which features are available.

**Important**: The Meeting SDK is for human use cases only. It does NOT support bots or AI notetakers. For bot/automated AI processing, use **rtms**.

## Availability

| Platform | Controller Available |
|----------|---------------------|
| Web | Limited (settings-based) |
| Android | ✅ `InMeetingAICompanionController` |
| iOS | ✅ `MobileRTCAICompanionController` |
| Windows | ✅ `IMeetingAICompanionController` |
| macOS | ✅ `ZoomSDKMeetingAICompanionController` |

## AI Companion Features

| Feature | Constant | Description |
|---------|----------|-------------|
| Query | `QUERY` | Ask AI Companion questions during the meeting |
| Smart Summary | `SMART_SUMMARY` | Auto-generate a meeting summary |
| Smart Recording | `SMART_RECORDING` | Highlight key moments in the recording |
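
A minimal sketch of turning these constants into display labels, assuming your app reads each feature's constant name as a string (for example via `feature.name()`). `AiFeature` and `FeatureLabels` are hypothetical app-side types, not SDK classes, and `FUTURE_FEATURE` is a made-up name standing in for a constant your app does not recognize.

```java
import java.util.ArrayList;
import java.util.Arrays;
import java.util.List;

// Hypothetical app-side mirror of the constants in the table (not an SDK type)
enum AiFeature {
    QUERY("Query"),
    SMART_SUMMARY("Smart Summary"),
    SMART_RECORDING("Smart Recording");

    final String label;

    AiFeature(String label) {
        this.label = label;
    }
}

// Hypothetical helper
class FeatureLabels {
    // Returns display labels in input order, skipping unrecognized constant names
    static List<String> labelsFor(List<String> constantNames) {
        List<String> labels = new ArrayList<>();
        for (String name : constantNames) {
            try {
                labels.add(AiFeature.valueOf(name).label);
            } catch (IllegalArgumentException unknown) {
                // valueOf throws for names not declared in AiFeature; ignore them
            }
        }
        return labels;
    }

    public static void main(String[] args) {
        // FUTURE_FEATURE is a made-up constant name
        List<String> names = Arrays.asList("QUERY", "SMART_SUMMARY", "FUTURE_FEATURE");
        System.out.println(labelsFor(names)); // prints [Query, Smart Summary]
    }
}
```

Skipping unknown names keeps the UI working if the feature list ever contains a constant the app was not built for.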

## Android

```java
import android.util.Log;
import java.util.List;
import us.zoom.sdk.*;

// Get AI Companion controller
InMeetingService inMeetingService = ZoomSDK.getInstance().getInMeetingService();
InMeetingAICompanionController aiController = inMeetingService.getInMeetingAICompanionController();

// Check if AI Companion is enabled for this meeting
boolean isEnabled = aiController.isAICompanionEnabled();
Log.d("AICompanion", "Enabled: " + isEnabled);

// Get available features
List<AICompanionFeature> features = aiController.getAvailableFeatures();
for (AICompanionFeature feature : features) {
    Log.d("AICompanion", "Feature available: " + feature.name());
}

// Check specific feature
boolean hasSummary = aiController.isFeatureAvailable(AICompanionFeature.SMART_SUMMARY);
```

### AI Companion Events (Android)

```java
// Listen for AI Companion status changes
// (the other InMeetingServiceListener callbacks are omitted here for brevity)
inMeetingService.addListener(new InMeetingServiceListener() {
    @Override
    public void onAICompanionActiveChanged(boolean isActive) {
        Log.d("AICompanion", "Active state changed: " + isActive);
    }

    @Override
    public void onAICompanionFeaturesChanged() {
        // The callback carries no payload, so re-query the available features
        List<AICompanionFeature> features = aiController.getAvailableFeatures();
        Log.d("AICompanion", "Features now available: " + features);
    }
});
```
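
Because `onAICompanionFeaturesChanged()` takes no arguments, the app has to work out what changed on its own. One way is to keep the previous feature set and diff it against the new one. This is a sketch assuming features are passed in as constant names; `FeatureChangeTracker` and its `+`/`-` prefixes are hypothetical, not part of the SDK.

```java
import java.util.ArrayList;
import java.util.Arrays;
import java.util.Collection;
import java.util.LinkedHashSet;
import java.util.List;
import java.util.Set;

// Hypothetical helper: remembers the last known feature set
class FeatureChangeTracker {
    private Set<String> previous = new LinkedHashSet<>();

    // Returns "+NAME" for added features, then "-NAME" for removed ones
    List<String> update(Collection<String> current) {
        Set<String> next = new LinkedHashSet<>(current);
        List<String> changes = new ArrayList<>();
        for (String feature : next) {
            if (!previous.contains(feature)) {
                changes.add("+" + feature);
            }
        }
        for (String feature : previous) {
            if (!next.contains(feature)) {
                changes.add("-" + feature);
            }
        }
        previous = next; // store the new set for the next call
        return changes;
    }

    public static void main(String[] args) {
        FeatureChangeTracker tracker = new FeatureChangeTracker();
        // prints [+QUERY, +SMART_SUMMARY]
        System.out.println(tracker.update(Arrays.asList("QUERY", "SMART_SUMMARY")));
        // prints [+SMART_RECORDING, -QUERY]
        System.out.println(tracker.update(Arrays.asList("SMART_SUMMARY", "SMART_RECORDING")));
    }
}
```

Calling `update` from the callback lets you notify users only about features that actually appeared or disappeared.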

## iOS (Swift)

```swift
import MobileRTC

// Get AI Companion controller
guard let meetingService = MobileRTC.shared().getMeetingService(),
      let aiController = meetingService.getInMeetingAICompanionController() else {
    return
}

// Check if AI Companion is enabled
let isEnabled = aiController.isAICompanionEnabled()
print("AI Companion enabled: \(isEnabled)")

// Get available features
if let features = aiController.getAvailableFeatures() as? [MobileRTCAICompanionFeature] {
    for feature in features {
        print("Feature: \(feature.rawValue)")
    }
}

// Check specific feature
let hasSummary = aiController.isFeatureAvailable(.smartSummary)
```

### AI Companion Events (iOS)

```swift
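import MobileRTC

// Implement the meeting service delegate
class MeetingDelegate: NSObject, MobileRTCMeetingServiceDelegate {
    func onAICompanionActiveChanged(_ isActive: Bool) {
        print("AI Companion active: \(isActive)")
    }

    func onAICompanionFeaturesChanged() {
        // Refresh available features
    }
}

// Register the delegate and keep a strong reference to it while the meeting runs
let meetingDelegate = MeetingDelegate()
MobileRTC.shared().getMeetingService()?.delegate = meetingDelegate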
```

## Windows (C++)

```cpp
#include "zoom_sdk.h"

// Get AI Companion controller
IMeetingService* meetingService = SDKInterfaceWrap::GetInst().GetMeetingService();
IMeetingAICompanionController* aiController = meetingService->GetMeetingAICompanionController();

// Check status
bool isEnabled = aiController->IsAICompanionEnabled();

// Get features
IList<AICompanionFeature>* features = aiController->GetAvailableFeatures();
for (int i = 0; i < features->GetCount(); i++) {
    AICompanionFeature feature = features->GetItem(i);
    // Process feature
}
```

## macOS (Objective-C)

```objc
#import <ZoomSDK/ZoomSDK.h>

// Get AI Companion controller
ZoomSDKMeetingService *meetingService = [[ZoomSDK sharedSDK] getMeetingService];
ZoomSDKMeetingAICompanionController *aiController = [meetingService getAICompanionController];

// Check status
BOOL isEnabled = [aiController isAICompanionEnabled];
NSLog(@"AI Companion enabled: %d", isEnabled);

// Get features
NSArray *features = [aiController getAvailableFeatures];
for (NSNumber *feature in features) {
    NSLog(@"Feature: %@", feature);
}
```

## Web SDK

The Web SDK doesn't expose direct AI Companion controls. AI Companion behavior is determined by:
- Account settings
- Meeting settings
- Host controls

```javascript
// AI Companion features are controlled by meeting/account settings
// The Web SDK respects these settings automatically

// You can check meeting info for AI-related settings
ZoomMtg.getCurrentMeetingInfo(function(result) {
  console.log('Meeting info:', result);
});
```

## Use Cases

### Display AI Companion Status

```java
// Android: Show UI indicator based on AI Companion status
public void updateAICompanionUI() {
    InMeetingAICompanionController aiController = getAIController();
    
    if (aiController.isAICompanionEnabled()) {
        aiIndicator.setVisibility(View.VISIBLE);
        
        if (aiController.isFeatureAvailable(AICompanionFeature.SMART_SUMMARY)) {
            summaryBadge.setVisibility(View.VISIBLE);
        }
    } else {
        aiIndicator.setVisibility(View.GONE);
    }
}
```
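
The visibility rules can also be kept apart from the Android views so they are testable without a live meeting. A minimal sketch, assuming a hypothetical `AiStatusSource` interface that your app implements by delegating to the controller; `IndicatorState` is likewise hypothetical.

```java
// Hypothetical interface: wrap the SDK controller behind it
interface AiStatusSource {
    boolean isEnabled();
    boolean isFeatureAvailable(String constantName);
}

// Hypothetical value object describing which views should be visible
class IndicatorState {
    final boolean showIndicator;
    final boolean showSummaryBadge;

    private IndicatorState(boolean showIndicator, boolean showSummaryBadge) {
        this.showIndicator = showIndicator;
        this.showSummaryBadge = showSummaryBadge;
    }

    static IndicatorState from(AiStatusSource source) {
        boolean enabled = source.isEnabled();
        // The badge requires AI Companion to be enabled and Smart Summary to be available
        boolean summary = enabled && source.isFeatureAvailable("SMART_SUMMARY");
        return new IndicatorState(enabled, summary);
    }

    public static void main(String[] args) {
        // Fake source: AI Companion disabled, every feature reported as available
        AiStatusSource disabled = new AiStatusSource() {
            public boolean isEnabled() { return false; }
            public boolean isFeatureAvailable(String constantName) { return true; }
        };
        IndicatorState state = IndicatorState.from(disabled);
        System.out.println(state.showIndicator + " " + state.showSummaryBadge); // prints false false
    }
}
```

Recomputing the whole state on each AI Companion event keeps both views in sync with the latest status.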

### Inform Users About AI Features

```swift
// iOS: Show alert about AI features
// getAIController() and showAlert(title:message:) are defined by your app
func showAICompanionInfo() {
    guard let aiController = getAIController() else { return }
    
    var features: [String] = []
    
    if aiController.isFeatureAvailable(.smartSummary) {
        features.append("Meeting Summary")
    }
    if aiController.isFeatureAvailable(.smartRecording) {
        features.append("Smart Recording")
    }
    
    if !features.isEmpty {
        let message = "AI Companion features active: \(features.joined(separator: ", "))"
        showAlert(title: "AI Companion", message: message)
    }
}
```

## Limitations

| Limitation | Notes |
|------------|-------|
| No bot support | Meeting SDK is for human use only |
| Read-only | Cannot enable/disable features via SDK |
| Settings-dependent | Features depend on account/meeting settings |
| No transcript access | Use REST API or RTMS for transcripts |
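
These limitations amount to a routing decision: the Meeting SDK covers status checks, and everything else goes elsewhere. A small sketch of that mapping as this page describes it; `Need` and `IntegrationRouter` are hypothetical names used only for illustration.

```java
// Hypothetical list of things an integration might need
enum Need {
    CHECK_STATUS,
    TOGGLE_FEATURE,
    BOT_PROCESSING,
    LIVE_TRANSCRIPT,
    POST_MEETING_CONTENT
}

// Hypothetical helper: names the place each need is handled
class IntegrationRouter {
    static String routeFor(Need need) {
        switch (need) {
            case CHECK_STATUS:
                return "Meeting SDK";
            case TOGGLE_FEATURE:
                return "account/meeting settings"; // the SDK is read-only here
            case BOT_PROCESSING:
            case LIVE_TRANSCRIPT:
                return "rtms";
            case POST_MEETING_CONTENT:
                return "zoom-rest-api"; // summaries and transcripts after the meeting
            default:
                throw new IllegalArgumentException("Unhandled need: " + need);
        }
    }

    public static void main(String[] args) {
        System.out.println(routeFor(Need.LIVE_TRANSCRIPT)); // prints rtms
    }
}
```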

## Related

- **[AI Companion Integration Use Case](../../general/use-cases/ai-companion-integration.md)** - Full integration guide
- **rtms** - For real-time transcript access
- **zoom-rest-api** - For meeting summaries and transcripts after meeting
