# Meeting SDK (Android) Pointers

This file provides a stable link target for Android Meeting SDK questions.

Start here:
- [../android/SKILL.md](../android/SKILL.md)

## Common Forum Questions

- How do I integrate the SDK with Gradle and resolve dependency conflicts?
- How do I implement a custom UI instead of the default UI?
- How do I access audio, video, and raw data?

## Practical Guidance

- Verify that you can join a meeting with the default UI before adding a custom UI or raw data access.
- Collect the logs and the specific error code; many issues come from version or parameter mismatches.
- For "Invalid signature" errors, follow `signature-playbook.md`.
- Use [../android/references/android-reference-map.md](../android/references/android-reference-map.md) for interface discovery and version drift checks.
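
For the "Invalid signature" case, a local check can rule out common parameter mismatches before deeper debugging. The following is a minimal sketch, assuming the signature is an HS256-signed JWT with `iat` and `exp` claims in seconds. The function `diagnose_signature` and its messages are hypothetical and not part of the SDK; `signature-playbook.md` remains the reference for the required claims.

```python
import base64
import hashlib
import hmac
import json
import time
from typing import List, Optional


def _b64url_decode(segment: str) -> bytes:
    # JWT segments omit base64 padding, so restore it before decoding.
    return base64.urlsafe_b64decode(segment + "=" * (-len(segment) % 4))


def diagnose_signature(token: str, secret: str, now: Optional[int] = None) -> List[str]:
    """Hypothetical helper: return the problems found in the token (empty if none)."""
    parts = token.split(".")
    if len(parts) != 3:
        return ["token does not have three segments"]
    header_b64, payload_b64, sig_b64 = parts

    try:
        header = json.loads(_b64url_decode(header_b64))
        claims = json.loads(_b64url_decode(payload_b64))
        signature = _b64url_decode(sig_b64)
    except ValueError:
        # Covers malformed base64, invalid UTF-8, and invalid JSON.
        return ["token segments could not be decoded"]
    if not isinstance(header, dict) or not isinstance(claims, dict):
        return ["header and payload must be JSON objects"]

    problems = []

    # Assumption: the token is signed with HS256 (HMAC-SHA256).
    if header.get("alg") != "HS256":
        problems.append("alg is not HS256")
    else:
        signing_input = f"{header_b64}.{payload_b64}".encode()
        expected = hmac.new(secret.encode(), signing_input, hashlib.sha256).digest()
        if not hmac.compare_digest(expected, signature):
            problems.append("signature does not match the secret")

    # Assumption: iat and exp are integer Unix timestamps in seconds.
    iat, exp = claims.get("iat"), claims.get("exp")
    if not isinstance(iat, int) or not isinstance(exp, int):
        problems.append("iat or exp is missing or not an integer")
        return problems

    now = int(time.time()) if now is None else now
    if iat > 10**11 or exp > 10**11:
        # Heuristic: values this large are usually milliseconds, not seconds.
        problems.append("iat or exp looks like milliseconds")
    elif exp <= now:
        problems.append("token has expired")
    elif iat > now:
        problems.append("iat is in the future")
    return problems
```

Run a check like this on a server or development machine so the secret never ships in the Android app. An empty result only means these local checks passed; the SDK may still reject the token for other reasons.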
