# Meeting SDK - Authorization

Generate JWT signatures for Meeting SDK authentication.

## Overview

The Meeting SDK uses JWT (JSON Web Token) signatures to authenticate users joining meetings. Signatures must be generated server-side to protect your SDK Secret, because anyone who holds the secret can create valid signatures.

## Prerequisites

- Meeting SDK Key and Secret from [Marketplace](https://marketplace.zoom.us/) (sign-in required)
- Server-side code to generate signatures
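
One way to keep these credentials on the server is to read them from the environment at startup. This is a minimal sketch; the variable names `ZOOM_SDK_KEY` and `ZOOM_SDK_SECRET` and the helper `loadSdkCredentials` are assumptions, not names Zoom requires.

```javascript
// Hypothetical helper. The environment variable names are assumptions.
function loadSdkCredentials(env = process.env) {
  const sdkKey = env.ZOOM_SDK_KEY;
  const sdkSecret = env.ZOOM_SDK_SECRET;

  // Fail at startup rather than signing tokens with an empty secret
  if (!sdkKey || !sdkSecret) {
    throw new Error('ZOOM_SDK_KEY and ZOOM_SDK_SECRET must be set');
  }
  return { sdkKey, sdkSecret };
}
```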

## JWT Structure

| Claim | Description |
|-------|-------------|
| `sdkKey` | Your SDK Key |
| `mn` | Meeting number |
| `role` | 0 = participant, 1 = host |
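| `iat` | Issued-at time (Unix epoch seconds) |
| `exp` | JWT expiration time (Unix epoch seconds) |
| `tokenExp` | Token expiration time (Unix epoch seconds); the examples in this guide set it equal to `exp` |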
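
To show where these claims end up, the sketch below assembles an HS256 JWT by hand with Node's built-in `crypto` module. The helper `signHs256` and every claim value are hypothetical placeholders, and it assumes a Node.js version with `base64url` encoding support.

```javascript
const { createHmac } = require('crypto');

// JSON-encode an object and convert it to unpadded base64url, as JWT requires
const encode = (obj) => Buffer.from(JSON.stringify(obj)).toString('base64url');

// Hypothetical helper: returns "header.payload.signature"
function signHs256(claims, secret) {
  const signingInput = `${encode({ alg: 'HS256', typ: 'JWT' })}.${encode(claims)}`;
  const signature = createHmac('sha256', secret)
    .update(signingInput)
    .digest('base64url');
  return `${signingInput}.${signature}`;
}

// Placeholder values for illustration only
const claims = {
  sdkKey: 'placeholder-sdk-key',
  mn: '1234567890',
  role: 0,
  iat: 1699992800,
  exp: 1700000010,
  tokenExp: 1700000010
};

const token = signHs256(claims, 'placeholder-sdk-secret');
```

The payload is encoded, not encrypted, so any client can read the claims. Only the signature depends on the SDK Secret.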

## Signature Generation Best Practices

### Short-Lived Tokens (Recommended)

For security, generate tokens with a short expiry so that a leaked signature stops working quickly:

```javascript
const iat = Math.floor(Date.now() / 1000) - 7200; // 2 hours in the past
const exp = Math.floor(Date.now() / 1000) + 10;   // 10 seconds from now

const payload = {
  sdkKey: SDK_KEY,
  mn: meetingNumber,
  role: role,
  iat: iat,
  exp: exp,
  tokenExp: exp
};
```

**Why this works:**
- `exp` is only 10 seconds after generation (short-lived for security)
- `iat` is set 2 hours in the past to satisfy Zoom's requirement that `exp - iat >= 2 hours`
- Token is generated just before joining, so 10 second window is sufficient
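
The arithmetic behind these points can be sketched with a fixed clock value. The helpers `buildTimestamps` and `isUnexpired` are hypothetical, and the expiry check follows the general JWT rule that the current time must be before `exp`; it is not Zoom's own validation code.

```javascript
const BACKDATE_SECONDS = 7200; // iat is moved 2 hours into the past
const WINDOW_SECONDS = 10;     // exp is 10 seconds after generation

// Hypothetical helper: derives all three time claims from one clock reading
function buildTimestamps(nowSeconds) {
  const exp = nowSeconds + WINDOW_SECONDS;
  return { iat: nowSeconds - BACKDATE_SECONDS, exp, tokenExp: exp };
}

// Hypothetical helper: a JWT is unexpired while the current time is before exp
function isUnexpired({ exp }, atSeconds) {
  return atSeconds < exp;
}

const now = 1700000000; // placeholder Unix time in seconds
const times = buildTimestamps(now);

console.log(times.exp - times.iat);        // 7210
console.log(isUnexpired(times, now + 9));  // true
console.log(isUnexpired(times, now + 10)); // false
```

The stated lifetime is 7210 seconds, but the usable window is 10 seconds. Network latency and server clock drift both count against that window.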

### Server-Side Example (Node.js)

```javascript
const jwt = require('jsonwebtoken');

function generateSignature(sdkKey, sdkSecret, meetingNumber, role) {
  const iat = Math.floor(Date.now() / 1000) - 7200; // 2 hours ago
  const exp = Math.floor(Date.now() / 1000) + 10;   // 10 seconds from now
  
  const payload = {
    sdkKey: sdkKey,
    mn: meetingNumber,
    role: role,
    iat: iat,
    exp: exp,
    tokenExp: exp
  };
  
  return jwt.sign(payload, sdkSecret, { algorithm: 'HS256' });
}
```
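
When a join attempt is rejected, it can help to check the output of `generateSignature` locally. The hypothetical helper below recomputes the HMAC, decodes the payload, and lists any claims from the JWT Structure table that are missing. It is a debugging sketch that assumes HS256 and does not check expiry.

```javascript
const { createHmac, timingSafeEqual } = require('crypto');

const REQUIRED_CLAIMS = ['sdkKey', 'mn', 'role', 'iat', 'exp', 'tokenExp'];

// Hypothetical debugging helper; assumes the token was signed with HS256
function inspectSignature(token, sdkSecret) {
  const parts = token.split('.');
  if (parts.length !== 3) {
    throw new Error('Malformed JWT');
  }
  const [header, payload, signature] = parts;

  // Recompute the HMAC and compare it in constant time
  const expected = createHmac('sha256', sdkSecret).update(`${header}.${payload}`).digest();
  const actual = Buffer.from(signature, 'base64url');
  if (actual.length !== expected.length || !timingSafeEqual(actual, expected)) {
    throw new Error('Signature does not match this SDK Secret');
  }

  // Decode the payload and report absent claims
  const claims = JSON.parse(Buffer.from(payload, 'base64url').toString('utf8'));
  const missing = REQUIRED_CLAIMS.filter((name) => !(name in claims));
  return { claims, missing };
}
```

For full verification, including expiry, `jwt.verify(token, sdkSecret, { algorithms: ['HS256'] })` from `jsonwebtoken` is the more complete option.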

## Role Values

| Role | Value | Description |
|------|-------|-------------|
| Participant | 0 | Join as an attendee |
| Host | 1 | Join as the host (requires the host key or ownership of the meeting) |
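
Because `role` is signed into the token, it is safer for the server to decide it than to accept it from the client. This sketch covers only the meeting-owner case; `resolveRole` and the `id` and `ownerId` fields are hypothetical names for data in your own application.

```javascript
const ROLE = Object.freeze({ PARTICIPANT: 0, HOST: 1 });

// Hypothetical helper. user.id and meeting.ownerId are assumed application fields.
function resolveRole(user, meeting, wantsHost) {
  const isOwner = user.id === meeting.ownerId;

  // Grant host only when it was requested and the user owns the meeting
  return wantsHost && isOwner ? ROLE.HOST : ROLE.PARTICIPANT;
}

const meeting = { ownerId: 'alice' }; // placeholder record
console.log(resolveRole({ id: 'alice' }, meeting, true)); // 1
console.log(resolveRole({ id: 'bob' }, meeting, true));   // 0
```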

## Security Guidelines

| Do | Don't |
|----|-------|
| Generate signatures server-side | Expose the SDK Secret in client code |
| Use short expiry times | Use long-lived tokens |
| Authenticate the user before generating a signature | Generate signatures for unauthenticated users |
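
These guidelines can be combined in a framework-independent request handler. This is a sketch under assumptions: `createSignatureHandler`, the `authenticate` and `sign` callbacks, the request and response shapes, and the digits-only meeting number check are all hypothetical. In practice, `sign` would wrap `generateSignature` with the server-held SDK Key and Secret.

```javascript
// Hypothetical factory. authenticate(request) returns a user or null;
// sign(meetingNumber, role) returns a short-lived JWT.
function createSignatureHandler({ authenticate, sign }) {
  return function handle(request) {
    // Refuse to sign anything for unauthenticated callers
    const user = authenticate(request);
    if (!user) {
      return { status: 401, body: { error: 'Not authenticated' } };
    }

    // Assumed format check: meeting numbers contain only digits
    const meetingNumber = String(request.meetingNumber ?? '');
    if (!/^\d+$/.test(meetingNumber)) {
      return { status: 400, body: { error: 'Invalid meeting number' } };
    }

    // Always sign as participant (0); only the signature leaves the server
    return { status: 200, body: { signature: sign(meetingNumber, 0) } };
  };
}
```

Passing `sign` in as a callback keeps the SDK Secret out of the request-handling code and lets the handler be tested with a stub.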

## Resources

- **Auth docs**: https://developers.zoom.us/docs/meeting-sdk/auth/
