# Bot Authentication - JWT, ZAK, and OBF Tokens

Understanding the different token types for Meeting SDK authentication, especially for bots joining meetings.

## Overview

Meeting SDK authentication involves several token types, each with a different purpose. This guide explains how JWT signatures, ZAK tokens, and OBF tokens differ and when each one is needed.

## Token Types Summary

| Token | Purpose | Always Required? | Deprecated? |
|-------|---------|------------------|-------------|
| **JWT Signature** | Initialize/authenticate Meeting SDK | **Yes** | **No** |
| **ZAK Token** | Authenticate as a Zoom user | No (situational) | **No** |
| **OBF Token** | Join external meetings with user attribution | No (ZAK or OBF required for external meetings from Feb 23, 2026) | **No** |

## Common Confusion

### JWT App Type vs JWT Signature

**This is the #1 source of confusion.**

| Term | What It Is | Status |
|------|------------|--------|
| **JWT App Type** | A Zoom app type for REST API authentication | **Deprecated** (migrated to Server-to-Server OAuth) |
| **JWT Signature** | A token generated using SDK credentials to authenticate Meeting SDK | **Still required and NOT deprecated** |

**Key Point:** The deprecation of JWT App Type does NOT affect Meeting SDK. You still need JWT signatures for SDK authentication.

---

## 1. JWT Signature (Always Required)

### What Is It?

A JWT (JSON Web Token) signature authenticates your application to use the Meeting SDK. Generate it server-side from your SDK Client ID and Client Secret so the secret never reaches the client.

### When to Use

**Always.** Every Meeting SDK join requires a JWT signature.

### How to Generate

```javascript
// Server-side (Node.js)
const KJUR = require('jsrsasign');

function generateSignature(sdkKey, sdkSecret, meetingNumber, role) {
  const iat = Math.round(Date.now() / 1000) - 30;  // 30 seconds ago
  const exp = iat + 60 * 60 * 2;                    // 2 hours from iat
  
  const payload = {
    sdkKey: sdkKey,        // Your SDK Client ID
    mn: meetingNumber,     // Meeting number to join
    role: role,            // 0 = participant, 1 = host
    iat: iat,
    exp: exp,
    tokenExp: exp
  };
  
  const header = { alg: 'HS256', typ: 'JWT' };
  
  return KJUR.jws.JWS.sign('HS256', 
    JSON.stringify(header), 
    JSON.stringify(payload), 
    sdkSecret              // Your SDK Client Secret
  );
}
```
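
When a join fails, it can help to confirm what the signature actually contains. Below is a minimal sketch that verifies an HS256 token locally and returns its claims, using only Node's built-in `crypto` module instead of `jsrsasign`. The helper name `inspectSignature` is hypothetical, and the sketch assumes the secret is used as plain UTF-8 bytes for the HMAC key.

```javascript
const { createHmac, timingSafeEqual } = require('crypto');

// Hypothetical debugging helper: check an HS256 JWT and return its claims.
// Assumption: the secret is used as UTF-8 bytes for the HMAC key.
function inspectSignature(token, sdkSecret) {
  const [header, payload, signature] = token.split('.');

  // HS256 signs the string "<header>.<payload>" with HMAC-SHA256
  const expected = createHmac('sha256', sdkSecret)
    .update(`${header}.${payload}`)
    .digest();
  const actual = Buffer.from(signature, 'base64url');

  // timingSafeEqual throws on unequal lengths, so compare lengths first
  if (actual.length !== expected.length || !timingSafeEqual(actual, expected)) {
    throw new Error('Signature does not match the SDK secret');
  }

  return JSON.parse(Buffer.from(payload, 'base64url').toString('utf8'));
}
```

Run it server-side only, since it needs the secret. A mismatch usually points at the wrong credentials; a match lets you check `mn`, `role`, `iat`, and `exp` directly.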

### Best Practice: Short-Lived Tokens

```javascript
// Generate token just before joining
const iat = Math.floor(Date.now() / 1000) - 7200;  // 2 hours in past
const exp = Math.floor(Date.now() / 1000) + 10;    // 10 seconds from now

// Why this works:
// - exp is short-lived (security)
// - exp - iat >= 2 hours (Zoom requirement)
// - Token generated right before use
```

### Role Values

| Role | Value | Description |
|------|-------|-------------|
| Participant | 0 | Join as attendee |
| Host | 1 | Join as host (requires being meeting owner or having host key) |
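
The role values and the short-lived timestamps can be combined into one claim builder. This is a minimal sketch: `ROLE` and `buildClaims` are hypothetical names, while the claim keys and offsets come from the snippets above.

```javascript
// Hypothetical constant mirroring the role table
const ROLE = Object.freeze({ PARTICIPANT: 0, HOST: 1 });

// Hypothetical helper: build the JWT payload right before joining
function buildClaims(sdkKey, meetingNumber, role, nowMs = Date.now()) {
  if (!Object.values(ROLE).includes(role)) {
    throw new RangeError(`Unknown role: ${role}`);
  }

  const now = Math.floor(nowMs / 1000); // JWT timestamps are in seconds
  const iat = now - 7200;               // 2 hours in the past
  const exp = now + 10;                 // 10 seconds from now

  return { sdkKey, mn: meetingNumber, role, iat, exp, tokenExp: exp };
}
```

A 10-second window is sufficient because the token is generated just before joining.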

---

## 2. ZAK Token (Zoom Access Key)

### What Is It?

A short-lived credential that proves your bot/app is authenticated as a specific Zoom user. Generated via the Zoom REST API.

### When to Use

| Scenario | ZAK Required? |
|----------|---------------|
| Meeting has "Only Authenticated Users Can Join" enabled | **Yes** |
| Starting a meeting as the host (when host not present) | **Yes** (host's ZAK) |
| Changing bot's profile picture to match a user | **Yes** |
| Regular meeting join | No |
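
The host, authenticated-only, and regular-join rows of the table can be sketched as a small decision function that reports whose ZAK to fetch. The function name, flags, and return values are hypothetical.

```javascript
// Hypothetical helper: decide whose ZAK (if any) a join needs
function zakRequirement({
  startAsHost = false,
  authenticatedOnly = false,
} = {}) {
  if (startAsHost) return 'host';       // Must be the host's ZAK
  if (authenticatedOnly) return 'any';  // Any Zoom account's ZAK
  return 'none';                        // Regular meeting join
}
```

The checks run from most to least specific, so a host start in an authenticated-only meeting still resolves to the host's ZAK.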

### How to Get ZAK Token

**Step 1: Get OAuth Access Token**

```bash
curl -X POST "https://zoom.us/oauth/token" \
  -H "Authorization: Basic {BASE64(client_id:client_secret)}" \
  -d "grant_type=authorization_code&code={auth_code}&redirect_uri={redirect_uri}"
```

**Step 2: Generate ZAK Token**

```bash
curl -X GET "https://api.zoom.us/v2/users/me/token?type=zak&ttl=7200" \
  -H "Authorization: Bearer {access_token}"
```

**Response:**
```json
{
  "token": "eyJ0eXAiOiJKV1QiLCJhbGciOiJIUzI1NiJ9..."
}
```
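
The two requests above can be sketched in Node.js as follows, assuming Node 18+ for the global `fetch`. The URLs and parameters come from the curl commands. `getAccessToken` and the injectable `fetchFn` parameter are hypothetical, and this is one possible body for the `getZAKToken` helper called in the complete join flow, not an official implementation.

```javascript
// Step 1 (hypothetical helper): exchange an authorization code for an access token
async function getAccessToken({ clientId, clientSecret, authCode, redirectUri }, fetchFn = fetch) {
  const basic = Buffer.from(`${clientId}:${clientSecret}`).toString('base64');
  const res = await fetchFn('https://zoom.us/oauth/token', {
    method: 'POST',
    headers: { Authorization: `Basic ${basic}` },
    // URLSearchParams form-encodes the values, including redirect_uri
    body: new URLSearchParams({
      grant_type: 'authorization_code',
      code: authCode,
      redirect_uri: redirectUri,
    }),
  });
  if (!res.ok) throw new Error(`OAuth request failed: ${res.status}`);
  return (await res.json()).access_token; // Standard OAuth 2.0 response field
}

// Step 2 (assumed implementation): request a ZAK for the token's owner
async function getZAKToken(accessToken, ttl = 7200, fetchFn = fetch) {
  const url = `https://api.zoom.us/v2/users/me/token?type=zak&ttl=${ttl}`;
  const res = await fetchFn(url, {
    headers: { Authorization: `Bearer ${accessToken}` },
  });
  if (!res.ok) throw new Error(`ZAK request failed: ${res.status}`);
  return (await res.json()).token;
}
```

Passing `fetchFn` lets you stub the network in tests. Keep both calls server-side, since Step 1 needs the client secret.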

### Required OAuth Scope

```
user:read:zak
```

### Using ZAK in SDK Join

```javascript
// Web SDK
ZoomMtg.join({
  signature: signature,      // JWT signature (always required)
  sdkKey: clientId,
  meetingNumber: meetingNumber,
  passWord: password,
  userName: "Meeting Bot",
  zak: zakToken,             // ZAK token for authenticated join
  success: (success) => console.log('Joined'),
  error: (error) => console.error(error)
});
```

### Key Properties

- **Short-lived**: Configurable TTL (typically 1-2 hours)
- **Any ZAK works for authenticated joins**: It doesn't need to come from a meeting participant (starting a meeting as host still requires the host's ZAK)
- **No concurrency limit**: One service account can generate unlimited tokens
- **Expiry checked at join**: A bot already in the meeting stays connected even if its ZAK expires

### Common Mistake

**Wrong:** The ZAK must come from a meeting participant.

**Right:** Any Zoom account's ZAK satisfies the "Only Authenticated Users Can Join" requirement. Create one service account (e.g., `meeting-bot@company.com`) for all your bots.

---

## 3. OBF Token (On-Behalf-Of Token)

### What Is It?

A new credential that ties your bot to a specific user who is present in the meeting. External meetings require either an OBF token or a ZAK starting **February 23, 2026**.

### Why Introduced?

Zoom introduced OBF tokens for accountability and transparency: the token makes clear which person in the meeting an SDK app is acting for.

### When to Use

| Date | External Meeting Requirement |
|------|------------------------------|
| Before Feb 23, 2026 | ZAK or OBF (optional) |
| **From Feb 23, 2026** | **ZAK or OBF required** |
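
The date rule can be expressed as a guard that runs before a join. This is a minimal sketch with hypothetical names; the exact cutover time is not specified here, so it compares calendar dates only.

```javascript
// Required for external meetings starting February 23, 2026
const ENFORCEMENT_START = '2026-02-23';

// Hypothetical helper: true when the join must carry a ZAK or OBF token
// under the external-meeting rule (joinDate is a YYYY-MM-DD string)
function externalTokenRequired(isExternalMeeting, joinDate) {
  return isExternalMeeting && joinDate >= ENFORCEMENT_START;
}
```

Since a token is accepted before the cutover too, sending one on every external join avoids depending on the exact time.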

### Critical Difference: OBF vs ZAK

| Aspect | ZAK Token | OBF Token |
|--------|-----------|-----------|
| User presence required | No | **Yes** - user MUST be in meeting |
| Bot disconnection | Stays if token owner leaves | **Immediately disconnected** if user leaves |
| Meeting scope | Any meeting | Specific meeting ID only |
| Attribution | Generic authentication | Tied to specific attending user |
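
The presence and scope rows of the table can be modeled as a local pre-check. Zoom enforces these rules itself; the sketch only mirrors them so a bot can avoid a join that is bound to fail. The function name and the `credential` shape (`type`, `meetingId`, `userId`) are hypothetical bookkeeping, not fields of the real tokens.

```javascript
// Hypothetical record kept by your app when it fetches a token:
//   { type: 'zak' } or { type: 'obf', meetingId, userId }
function credentialAllowsMeeting(credential, meetingId, presentUserIds) {
  switch (credential.type) {
    case 'zak':
      return true; // Any meeting, no presence requirement
    case 'obf':
      // Bound to one meeting ID and to the authorizing user being present
      return (
        String(credential.meetingId) === String(meetingId) &&
        presentUserIds.has(credential.userId)
      );
    default:
      throw new TypeError(`Unknown credential type: ${credential.type}`);
  }
}
```

The same condition explains the disconnection row: once the authorizing user leaves, the OBF branch turns false while the ZAK branch does not change.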

### How to Get OBF Token

**Step 1: Get OAuth Access Token** (same as ZAK)

**Step 2: Generate OBF Token**

```bash
curl -X GET "https://api.zoom.us/v2/users/me/token?type=onbehalf&meeting_id={meeting_id}" \
  -H "Authorization: Bearer {access_token}"
```

**Response:**
```json
{
  "token": "eyJ0eXAiOiJKV1QiLCJhbGciOiJIUzI1NiJ9..."
}
```
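
The same request can be sketched in Node.js, assuming Node 18+ for the global `fetch`. The endpoint and query parameters come from the curl command; this is one possible body for the `getOBFToken` helper called in the complete join flow, and the `fetchFn` parameter is a hypothetical addition for testing.

```javascript
// Assumed implementation. accessToken must belong to the user who will attend the meeting.
async function getOBFToken(accessToken, meetingId, fetchFn = fetch) {
  const query = new URLSearchParams({
    type: 'onbehalf',
    meeting_id: String(meetingId), // The token is valid for this meeting only
  });
  const res = await fetchFn(`https://api.zoom.us/v2/users/me/token?${query}`, {
    headers: { Authorization: `Bearer ${accessToken}` },
  });
  if (!res.ok) throw new Error(`OBF request failed: ${res.status}`);
  return (await res.json()).token;
}
```

Unlike a ZAK, the result cannot be shared across meetings, so request one per meeting.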

### Required OAuth Scope

```
user:read:token
```

### Using OBF in SDK Join

```javascript
// Web SDK
ZoomMtg.join({
  signature: signature,      // JWT signature (always required)
  sdkKey: clientId,
  meetingNumber: meetingNumber,
  passWord: password,
  userName: "Meeting Bot",
  obfToken: obfToken,        // OBF token (NOT zak)
  success: (success) => console.log('Joined'),
  error: (error) => console.error(error)
});
```

**Important:** `zak` and `obfToken` are **mutually exclusive**. Use only one.
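
One way to enforce this is to build the join options in a single place and reject the invalid combination early. A minimal sketch, where `buildJoinOptions` is a hypothetical helper and the option keys match the join examples above:

```javascript
// Hypothetical helper: attach at most one user token to the join options
function buildJoinOptions(base, { zak, obfToken } = {}) {
  if (zak && obfToken) {
    throw new Error('zak and obfToken are mutually exclusive');
  }
  const options = { ...base }; // signature, sdkKey, meetingNumber, passWord, userName
  if (zak) options.zak = zak;
  if (obfToken) options.obfToken = obfToken;
  return options;
}
```

Unused keys are left out entirely rather than set to `null`, so the SDK only sees the token you intend to send.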

### Handling Join Failures

If bot joins before authorizing user is in meeting:

```javascript
// SDK v6.6.10+ returns specific error code
// MEETING_FAIL_AUTHORIZED_USER_NOT_INMEETING

async function joinWithRetry(joinOptions, maxRetries = 5) {
  for (let i = 0; i < maxRetries; i++) {
    try {
      await ZoomMtg.join(joinOptions);
      return; // Success
    } catch (error) {
      if (error.code === 'MEETING_FAIL_AUTHORIZED_USER_NOT_INMEETING') {
        console.log(`User not in meeting yet. Retry ${i + 1}/${maxRetries}`);
        await sleep(3000); // Wait 3 seconds
      } else {
        throw error; // Different error, don't retry
      }
    }
  }
  throw new Error('Max retries exceeded - user never joined meeting');
}
```

### OBF Token Mapping

An OBF token is tied to one user and one meeting ID, so you must map users to their meetings. Two sources for that mapping:

1. **Zoom Meetings API**: `GET /users/{userId}/meetings`
2. **Calendar integration**: Parse meeting invites from Google Calendar/Outlook
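
For the calendar route, a minimal sketch could pull meeting IDs out of invite text and index which authorized users expect to attend. The helper names and the `{ userId, text }` invite shape are hypothetical, and the pattern assumes links of the form `zoom.us/j/<meeting_id>`.

```javascript
// Hypothetical helper. Assumption: invites contain a link like zoom.us/j/<meeting_id>
function extractMeetingId(text) {
  const match = /zoom\.us\/j\/(\d+)/.exec(text);
  return match ? match[1] : null;
}

// Hypothetical helper: build a Map of meetingId -> Set of userIds
function mapMeetingsToUsers(invites) {
  const index = new Map();
  for (const { userId, text } of invites) {
    const meetingId = extractMeetingId(text);
    if (meetingId === null) continue; // Skip invites without a matching link
    if (!index.has(meetingId)) index.set(meetingId, new Set());
    index.get(meetingId).add(userId);
  }
  return index;
}
```

Keeping a set per meeting gives you fallback candidates when the first user does not show up.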

---

## Complete Bot Join Flow

### Current (Pre-Feb 2026)

```javascript
// 1. Generate JWT signature (always required)
const signature = await generateSignature(sdkKey, sdkSecret, meetingNumber, 0);

// 2. Optionally get ZAK for authenticated-only meetings
let zakToken = null;
if (meetingRequiresAuth) {
  zakToken = await getZAKToken(accessToken);
}

// 3. Join meeting
await ZoomMtg.join({
  signature: signature,
  sdkKey: sdkKey,
  meetingNumber: meetingNumber,
  passWord: password,
  userName: "Meeting Bot",
  zak: zakToken,  // Optional
});
```

### Post-Feb 2026 (External Meetings)

```javascript
// 1. Generate JWT signature (always required)
const signature = await generateSignature(sdkKey, sdkSecret, meetingNumber, 0);

// 2. For external meetings, get OBF token
const obfToken = await getOBFToken(accessToken, meetingNumber);

// 3. Wait for authorizing user to join (if using OBF)
// ... implement retry logic ...

// 4. Join meeting
await ZoomMtg.join({
  signature: signature,
  sdkKey: sdkKey,
  meetingNumber: meetingNumber,
  passWord: password,
  userName: "Meeting Bot",
  obfToken: obfToken,  // For external meetings
});
```

---

## Linux Bot Implementation

For headless Linux bots, use the official sample:

```bash
# Clone sample repository
git clone git@github.com:zoom/meetingsdk-headless-linux-sample.git

# Configure (sample.config.toml)
[credentials]
client_id = "YOUR_CLIENT_ID"
client_secret = "YOUR_CLIENT_SECRET"

[meeting]
join_url = "https://zoom.us/j/123456789?pwd=xxx"
# OR
meeting_id = 123456789
password = "abc123"

# Optional tokens
zak_token = "..."   # For authenticated joins
obf_token = "..."   # For external meetings

# Run with Docker
docker compose up
```

---

## Common Mistakes

| Mistake | Reality | Fix |
|---------|---------|-----|
| JWT signatures are deprecated | Only JWT App Type is deprecated | Continue using JWT signatures for SDK |
| ZAK must be from meeting participant | Any Zoom account's ZAK works | Use single service account |
| Using both ZAK and OBF together | They're mutually exclusive | Use only one |
| Generating OBF before user in meeting | OBF requires user presence | Implement retry logic |
| Development credentials for external meetings | Dev credentials only work for your account | Get production credentials (4-6 week review) |

---

## Timeline

| Date | Change |
|------|--------|
| **Now** | JWT signatures required; ZAK optional |
| **Nov 2025** | SDK v6.6.10 with OBF-specific error codes |
| **Feb 23, 2026** | **OBF or ZAK required for external meetings** |

---

## OAuth Scopes Summary

| Token | Required Scope |
|-------|----------------|
| ZAK Token | `user:read:zak` |
| OBF Token | `user:read:token` |
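
To fail early on a missing scope, you could compare this table against the scopes granted to the access token. A minimal sketch, assuming the OAuth response includes a space-delimited `scope` string as defined by OAuth 2.0; `REQUIRED_SCOPE` and `hasRequiredScope` are hypothetical names.

```javascript
// Hypothetical lookup mirroring the table above
const REQUIRED_SCOPE = { zak: 'user:read:zak', obf: 'user:read:token' };

// Assumption: grantedScopes is the space-delimited "scope" value from the OAuth response
function hasRequiredScope(tokenType, grantedScopes) {
  const required = REQUIRED_SCOPE[tokenType];
  if (required === undefined) {
    throw new TypeError(`Unknown token type: ${tokenType}`);
  }
  // Split into whole scope names so partial matches don't count
  return grantedScopes.split(/\s+/).includes(required);
}
```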

## Resources

- **Meeting SDK Auth**: https://developers.zoom.us/docs/meeting-sdk/auth/
- **OBF Token Announcement**: https://developers.zoom.us/blog/transition-to-obf-token-meetingsdk-apps/
- **Linux SDK Sample**: https://github.com/zoom/meetingsdk-headless-linux-sample
- **Developer Forum**: https://devforum.zoom.us/
