# Breakout Rooms

Programmatically manage breakout rooms in Zoom meetings with the REST API and the platform SDKs.

## Overview

Breakout rooms allow hosts to split meeting participants into smaller groups. This guide covers SDK APIs for creating, managing, and controlling breakout rooms.

## Platform Support

| Platform | Support Level | Notes |
|----------|---------------|-------|
| **Web SDK** | Full | Complete API |
| **iOS SDK** | Full | Creator + Admin helpers |
| **Android SDK** | Full | Creator + Admin helpers |
| **Windows SDK** | Full | Controller interface |
| **macOS SDK** | Full | Controller interface |
| **Linux SDK** | Limited | Basic functionality only |
| **Video SDK** | Different | Uses "Subsessions" - not native breakout rooms |

**Important:** Video SDK does NOT have native breakout rooms. It uses a "Subsessions" concept requiring manual session management.

## REST API: Pre-assigned Rooms

Create meetings with pre-assigned breakout rooms:

```http
POST /v2/users/{userId}/meetings
```

```json
{
  "topic": "Team Workshop",
  "type": 2,
  "settings": {
    "breakout_room": {
      "enable": true,
      "rooms": [
        {
          "name": "Team Alpha",
          "participants": ["user1@example.com", "user2@example.com"]
        },
        {
          "name": "Team Beta",
          "participants": ["user3@example.com", "user4@example.com"]
        }
      ]
    }
  }
}
```

**Limitation:** Pre-assigned rooms are NOT auto-opened. The host must manually open breakout rooms when the meeting starts. There is NO REST API to auto-open rooms.
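
A minimal sketch of building and sending this request from Node.js 18+, assuming the `https://api.zoom.us` host and an OAuth access token you have already obtained. The helper names `buildPreassignedMeeting` and `createMeeting` are hypothetical, and `fetchImpl` exists only so the HTTP call can be swapped out in tests.

```javascript
// Hypothetical helper: turn { roomName: [emails] } into the request body.
function buildPreassignedMeeting(topic, assignments) {
  return {
    topic,
    type: 2, // Scheduled meeting
    settings: {
      breakout_room: {
        enable: true,
        rooms: Object.entries(assignments).map(([name, participants]) => ({
          name,
          participants
        }))
      }
    }
  };
}

// Hypothetical helper: POST the body and return the parsed response.
// Assumption: api.zoom.us host with bearer-token authentication.
async function createMeeting(userId, accessToken, body, fetchImpl = fetch) {
  const url = `https://api.zoom.us/v2/users/${encodeURIComponent(userId)}/meetings`;
  const response = await fetchImpl(url, {
    method: 'POST',
    headers: {
      Authorization: `Bearer ${accessToken}`,
      'Content-Type': 'application/json'
    },
    body: JSON.stringify(body)
  });
  if (!response.ok) {
    throw new Error(`Create meeting failed with HTTP ${response.status}`);
  }
  return response.json();
}
```

Usage: `await createMeeting(userId, token, buildPreassignedMeeting('Team Workshop', { 'Team Alpha': ['user1@example.com'] }))`.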

---

## Web SDK Implementation

### Create Breakout Rooms

```javascript
// Create 5 rooms with auto-generated names (Room 1, Room 2, etc.)
ZoomMtg.BreakoutRoom.createBreakoutRoom({
  data: 5,
  success: (response) => console.log('Rooms created:', response),
  error: (error) => console.error('Error:', error)
});

// Create named rooms
ZoomMtg.BreakoutRoom.createBreakoutRoom({
  data: [
    { name: 'Engineering' },
    { name: 'Design' },
    { name: 'Product' }
  ],
  success: (response) => console.log('Rooms created:', response),
  error: (error) => console.error('Error:', error)
});
```

### Get Breakout Rooms

```javascript
ZoomMtg.BreakoutRoom.getBreakoutRooms({
  success: (response) => {
    const rooms = response.result.rooms;
    rooms.forEach(room => {
      console.log(`Room ID: ${room.boId}, Name: ${room.name}`);
    });
  },
  error: (error) => console.error('Error:', error)
});
```

### Assign Participants

```javascript
// Get unassigned attendees first
ZoomMtg.BreakoutRoom.getUnassignedAttendeeList({
  success: (response) => {
    const unassigned = response.result.unassignedAttendeeList;
    console.log('Unassigned:', unassigned);
  },
  error: (error) => console.error('Error:', error)
});

// Assign user to a room
ZoomMtg.BreakoutRoom.assignUserToBreakoutRoom({
  targetRoomId: 'room-id-here',
  userId: 12345678,
  success: (response) => console.log('Assigned:', response),
  error: (error) => console.error('Error:', error)
});
```
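
To place many attendees at once, one option is round-robin assignment. This sketch takes a list of user IDs and reads each room's `boId`; `planAssignments` and `assignEvenly` are hypothetical helpers, and `breakoutApi` stands in for `ZoomMtg.BreakoutRoom`.

```javascript
// Hypothetical helper: deal attendees into rooms in round-robin order.
// Rooms have `boId`.
function planAssignments(rooms, userIds) {
  if (rooms.length === 0) {
    throw new Error('Create at least one room before assigning');
  }
  return userIds.map((userId, i) => ({
    userId,
    targetRoomId: rooms[i % rooms.length].boId
  }));
}

// Hypothetical helper: apply the plan one call at a time, stopping on the first error.
async function assignEvenly(breakoutApi, rooms, userIds) {
  for (const { userId, targetRoomId } of planAssignments(rooms, userIds)) {
    await new Promise((success, error) =>
      breakoutApi.assignUserToBreakoutRoom({ targetRoomId, userId, success, error })
    );
  }
}
```

If the rooms start empty, round-robin keeps their sizes within one participant of each other.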

### Move Participants Between Rooms

```javascript
ZoomMtg.BreakoutRoom.moveUserToBreakoutRoom({
  targetRoomId: 'destination-room-id',
  userId: 12345678,
  success: (response) => console.log('Moved:', response),
  error: (error) => console.error('Error:', error)
});
```

### Open Breakout Rooms

```javascript
ZoomMtg.BreakoutRoom.openBreakoutRooms({
  options: {
    isAutoJoinRoom: false,              // Let participants choose
    isBackToMainSessionEnabled: true,   // Allow returning to main
    isTimerEnabled: true,               // Enable countdown
    timerDuration: 1800,                // 30 minutes (seconds)
    needCountDown: true,                // Show countdown
    waitSeconds: 60                     // Wait before auto-join
  },
  success: (response) => console.log('Rooms opened:', response),
  error: (error) => console.error('Error:', error)
});
```
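
Because these calls report results through callbacks, each step should wait for the previous one to succeed. A minimal sketch that creates, lists, and opens rooms in order, where `callBreakout` and `createAndOpenRooms` are hypothetical helpers and `breakoutApi` stands in for `ZoomMtg.BreakoutRoom`:

```javascript
// Hypothetical helper: wrap a success/error callback method in a Promise.
function callBreakout(breakoutApi, method, params = {}) {
  return new Promise((success, error) =>
    breakoutApi[method]({ ...params, success, error })
  );
}

// Hypothetical helper: create named rooms, read them back, then open them.
async function createAndOpenRooms(breakoutApi, names, options) {
  await callBreakout(breakoutApi, 'createBreakoutRoom', {
    data: names.map((name) => ({ name }))
  });
  const response = await callBreakout(breakoutApi, 'getBreakoutRooms');
  await callBreakout(breakoutApi, 'openBreakoutRooms', { options });
  return response.result.rooms;
}
```

If any step fails, the returned promise rejects and the later steps do not run.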

### Close Breakout Rooms

```javascript
ZoomMtg.BreakoutRoom.closeBreakoutRooms({
  success: (response) => console.log('Rooms closed:', response),
  error: (error) => console.error('Error:', error)
});
```

### Broadcast Message

```javascript
ZoomMtg.BreakoutRoom.broadcast({
  message: 'Please return to the main room in 2 minutes',
  success: (response) => console.log('Broadcast sent:', response),
  error: (error) => console.error('Error:', error)
});
```
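
A broadcast like this can be timed against the room timer. In the sketch below, `warningDelayMs` and `scheduleWarning` are hypothetical helpers, `breakoutApi` stands in for `ZoomMtg.BreakoutRoom`, and `schedule` defaults to `setTimeout`.

```javascript
// Hypothetical helper: milliseconds to wait so the warning fires
// `leadSeconds` before a timer of `timerDuration` seconds ends.
function warningDelayMs(timerDuration, leadSeconds) {
  return Math.max(0, timerDuration - leadSeconds) * 1000;
}

// Hypothetical helper: call when the room timer starts.
function scheduleWarning(breakoutApi, timerDuration, leadSeconds, message, schedule = setTimeout) {
  return schedule(() => {
    breakoutApi.broadcast({
      message,
      success: (response) => console.log('Broadcast sent:', response),
      error: (error) => console.error('Error:', error)
    });
  }, warningDelayMs(timerDuration, leadSeconds));
}
```

With a 1800-second timer and a 120-second lead, the warning fires after 1680 seconds. Pass the returned handle to `clearTimeout` if the rooms close early.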

### Check User Status

```javascript
// Get current user's breakout room
ZoomMtg.BreakoutRoom.getCurrentBreakoutRoom({
  success: (response) => {
    const { roomId, name, attendeeStatus } = response.result;
    console.log(`Current room: ${name}, Status: ${attendeeStatus}`);
  },
  error: (error) => console.error('Error:', error)
});

// attendeeStatus values:
// 1: UNASSIGNED - Not assigned to any room
// 2: ASSIGNED_NOT_JOIN - Assigned but hasn't joined yet
// 3: IN_BO - Currently in breakout room
```

---

## iOS SDK Implementation

### Get Helpers

```objc
#import <MobileRTC/MobileRTC.h>

// Get meeting service
MobileRTCMeetingService *meetingService = [[MobileRTC sharedRTC] getMeetingService];

// Get breakout room creator (for creating rooms)
MobileRTCBOCreator *boCreator = [meetingService getCreatorHelper];

// Get breakout room admin (for managing rooms)
MobileRTCBOAdmin *boAdmin = [meetingService getAdminHelper];
```

### Create Rooms

```objc
// Create 3 breakout rooms
[boCreator createBreakoutRoom:3 completion:^(NSError *error) {
    if (error) {
        NSLog(@"Error: %@", error.localizedDescription);
    } else {
        NSLog(@"Rooms created");
    }
}];

// Create room with specific name
[boCreator createBreakoutRoomWithName:@"Engineering" completion:^(NSError *error) {
    // Handle result
}];
```

### Manage Rooms

```objc
// Open all rooms
[boAdmin openAllRoomsCompletion:^(NSError *error) {
    if (!error) {
        NSLog(@"Rooms opened");
    }
}];

// Assign user to room
[boAdmin assignUser:userId toRoom:roomId completion:^(NSError *error) {
    if (!error) {
        NSLog(@"User assigned");
    }
}];

// Close all rooms
[boAdmin closeAllRoomsCompletion:^(NSError *error) {
    if (!error) {
        NSLog(@"Rooms closed");
    }
}];
```

### Event Handling

```objc
@interface MyDelegate : NSObject <MobileRTCMeetingServiceDelegate>
@end

@implementation MyDelegate

- (void)onMeetingBreakoutRoomStatusChanged:(MobileRTCBreakoutRoomStatus)status {
    switch (status) {
        case MobileRTCBreakoutRoomStatusNotStarted:
            NSLog(@"Breakout rooms not started");
            break;
        case MobileRTCBreakoutRoomStatusStarted:
            NSLog(@"Breakout rooms started");
            break;
        case MobileRTCBreakoutRoomStatusClosed:
            NSLog(@"Breakout rooms closed");
            break;
    }
}

@end
```

---

## Android SDK Implementation

### Get Helpers

```kotlin
import us.zoom.sdk.ZoomSDK

val zoomSDK = ZoomSDK.getInstance()
val meetingService = zoomSDK.meetingService
val boController = meetingService?.inMeetingBreakoutRoomController

// Get creator (for creating rooms)
val creator = boController?.getCreatorHelper()

// Get admin (for managing rooms)
val admin = boController?.getAdminHelper()
```

### Create Rooms

```kotlin
import android.util.Log

// Create breakout rooms
val error = creator?.createBreakoutRoom(5)  // Create 5 rooms
if (error == SDKError.SDKERR_SUCCESS) {
    Log.d("Breakout", "Rooms created")
}

// Create room with name
creator?.createBreakoutRoomWithName("Engineering")
```

### Manage Rooms

```kotlin
// Open all rooms
admin?.openAllRooms()

// Assign user to room
admin?.assignUser(userId, roomId)

// Move user between rooms
admin?.assignUser(userId, newRoomId)  // Removes from old room

// Broadcast message
admin?.broadcastToAll("Please return in 2 minutes")

// Close all rooms
admin?.closeAllRooms()
```

---

## Windows/macOS SDK Implementation

### Windows (C++)

```cpp
#include "meeting_breakout_rooms_interface.h"

class MyBreakoutRoomsEvent : public IMeetingBreakoutRoomsEvent {
public:
    void OnBreakoutRoomsStartedNotification(const wchar_t* stBID) override {
        // Handle breakout rooms started
        wprintf(L"Breakout rooms started: %s\n", stBID);
    }
};

// Get controller
IMeetingBreakoutRoomsController* pController = 
    pMeetingService->GetBreakoutRoomsController(nullptr);

// Set event handler
pController->SetEvent(new MyBreakoutRoomsEvent());

// Get list of rooms
IList<IBreakoutRoomsInfo*>* pRoomList = pController->GetBreakoutRoomsInfoList();
for (int i = 0; i < pRoomList->GetItemCount(); ++i) {
    IBreakoutRoomsInfo* pRoom = pRoomList->GetItem(i);
    wprintf(L"Room: %s (ID: %s)\n", 
            pRoom->GetBreakoutRoomName(), 
            pRoom->GetBID());
}

// Join a breakout room
pController->JoinBreakoutRoom(L"room-id");

// Leave breakout room
pController->LeaveBreakoutRoom();
```

### macOS (Objective-C)

```objc
#import <ZoomSDK/ZoomSDK.h>

// Get controller
ZoomSDKBreakoutRoomsController *boController =
    [[[ZoomSDK sharedSDK] getMeetingService] getBreakoutRoomsController];

// Join breakout room
[boController requestJoinBreakoutRoom:@"room-id"];

// Leave breakout room
[boController requestLeaveBreakoutRoom];

// Close all rooms (host only)
[boController requestCloseAllBreakoutRooms];
```

---

## Permissions

### Host/Co-Host Restrictions

| Action | Host | Co-Host | Participant |
|--------|------|---------|-------------|
| Create breakout rooms | ✅ | ✅ | ❌ |
| Open breakout rooms | ✅ | ✅ | ❌ |
| Close breakout rooms | ✅ | ✅ | ❌ |
| Assign participants | ✅ | ✅ | ❌ |
| Move participants | ✅ | ❌ | ❌ |
| Broadcast messages | ✅ | ✅ | ❌ |
| Join any room | ✅ | ✅* | ❌ |

\*Co-hosts can join only the rooms the host has assigned them to.
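
The table can be encoded as a lookup to hide controls a user cannot use. This is a sketch of app-side logic, not an SDK call; the role strings, action keys, and `canPerform` are hypothetical names.

```javascript
// Hypothetical action keys and role names mirroring the permissions table.
const BREAKOUT_PERMISSIONS = {
  create: ['host', 'cohost'],
  open: ['host', 'cohost'],
  close: ['host', 'cohost'],
  assign: ['host', 'cohost'],
  move: ['host'],
  broadcast: ['host', 'cohost'],
  joinAny: ['host', 'cohost']
};

// Returns true if the role may perform the action.
// A co-host may join a room only when the host assigned them to it.
function canPerform(role, action, { assignedByHost = false } = {}) {
  const allowed = BREAKOUT_PERMISSIONS[action] ?? [];
  if (!allowed.includes(role)) return false;
  if (action === 'joinAny' && role === 'cohost') return assignedByHost;
  return true;
}
```

A check like this only shapes the UI; keep handling permission errors from the SDK calls.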

---

## Limitations

### Capacity Limits

| Account Type | Max Rooms | Max Participants |
|--------------|-----------|------------------|
| Standard | 50 rooms | 500 total |
| Large Meeting Add-on | 100 rooms | 1,000 total |
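
A small pre-flight check against these limits can catch an oversized plan before any SDK call. A minimal sketch; the account keys and `checkCapacity` are hypothetical, and it assumes your app already knows the account type.

```javascript
// Limits from the capacity table; the keys are hypothetical names.
const CAPACITY_LIMITS = {
  standard: { maxRooms: 50, maxParticipants: 500 },
  largeMeeting: { maxRooms: 100, maxParticipants: 1000 }
};

// Returns a list of problems; an empty list means the plan fits.
function checkCapacity(accountType, roomCount, participantCount) {
  const limits = CAPACITY_LIMITS[accountType];
  if (!limits) throw new Error(`Unknown account type: ${accountType}`);

  const problems = [];
  if (roomCount > limits.maxRooms) {
    problems.push(`Too many rooms: ${roomCount} > ${limits.maxRooms}`);
  }
  if (participantCount > limits.maxParticipants) {
    problems.push(`Too many participants: ${participantCount} > ${limits.maxParticipants}`);
  }
  return problems;
}
```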

### Recording Limitations

- **Cloud Recording**: Only records the **main session**
- **Local Recording**: Records only the room the recorder is in
- **Host cannot record** breakout rooms they're not in

### Cannot Auto-Open Pre-Assigned Rooms

**Critical:** There is NO API to auto-open pre-assigned breakout rooms. The host MUST manually open rooms when the meeting starts.

### Session Timeout

If no participant remains in the main session while breakout rooms are open, the main session may close after a timeout. Keep at least one participant (the host or a bot) in the main session.
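
One way to enforce this is to exclude a designated anchor from assignment. A minimal sketch, assuming participants expose a `userId` field; `assignableParticipants` and `anchorId` are hypothetical names.

```javascript
// Hypothetical helper: return everyone except the anchor (host or bot),
// who stays in the main session. Assumption: participants have `userId`.
function assignableParticipants(participants, anchorId) {
  if (!participants.some((p) => p.userId === anchorId)) {
    throw new Error('Anchor must be present to keep the main session occupied');
  }
  return participants.filter((p) => p.userId !== anchorId);
}
```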

---

## Best Practices

### 1. Check Support Before Creating

```javascript
ZoomMtg.BreakoutRoom.getBreakoutRoomOptions({
  success: (response) => {
    if (response.result.isSupportBreakoutRoom) {
      // Proceed to create rooms
    }
  },
  error: (error) => console.error('Error:', error)
});
```

### 2. Handle User Status

```javascript
// Check before assigning
ZoomMtg.BreakoutRoom.getUserStatus({
  userId: userId,
  success: (response) => {
    const { attendeeStatus } = response.result;
    if (attendeeStatus === 3) {  // IN_BO
      // User already in a room - move instead of assign
    }
  },
  error: (error) => console.error('Error:', error)
});
```
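
The branch can be completed as a single helper that picks the right call. A minimal sketch: `assignOrMove` is a hypothetical name, and `breakoutApi` stands in for `ZoomMtg.BreakoutRoom`.

```javascript
const UNASSIGNED = 1; // attendeeStatus: not assigned to any room
const IN_BO = 3; // attendeeStatus: currently in a breakout room

// Hypothetical helper: move users already in a room, assign unassigned users.
async function assignOrMove(breakoutApi, userId, targetRoomId) {
  const statusResponse = await new Promise((success, error) =>
    breakoutApi.getUserStatus({ userId, success, error })
  );
  const { attendeeStatus } = statusResponse.result;
  if (attendeeStatus !== IN_BO && attendeeStatus !== UNASSIGNED) {
    return null; // No call made
  }
  const method =
    attendeeStatus === IN_BO
      ? 'moveUserToBreakoutRoom'
      : 'assignUserToBreakoutRoom';

  await new Promise((success, error) =>
    breakoutApi[method]({ targetRoomId, userId, success, error })
  );
  return method; // Report which call was made
}
```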

### 3. Error Handling

```javascript
function handleBreakoutError(error) {
  switch (error.method) {
    case 'createBreakoutRoom':
      if (error.errorMessage.includes('not support')) {
        alert('Breakout rooms not enabled for this meeting');
      }
      break;
    case 'assignUserToBreakoutRoom':
      if (error.errorMessage.includes('not host')) {
        alert('Only host/co-host can assign participants');
      }
      break;
  }
}
```

---

## Video SDK Note

Video SDK does **NOT** have native breakout rooms. Instead, use "Subsessions":

1. Create separate Video SDK sessions
2. Move participants between sessions programmatically
3. Implement your own room management logic
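
These steps can be sketched as app-side bookkeeping. Nothing here is a Video SDK API: `SessionDirectory` is a hypothetical class, and `notify` is an assumed callback (for example, over your own signaling channel) that tells a participant's client to leave its current session and join the named one.

```javascript
// Hypothetical room manager that treats each room as a separate session.
class SessionDirectory {
  constructor(mainSession, notify) {
    this.mainSession = mainSession;
    this.notify = notify; // Assumed callback: (userId, sessionName) => void
    this.sessions = new Set([mainSession]);
    this.locations = new Map(); // userId -> session name
  }

  // Step 1: register a separate session as a room
  addRoom(sessionName) {
    this.sessions.add(sessionName);
  }

  // Users with no recorded location are treated as in the main session
  locationOf(userId) {
    return this.locations.get(userId) ?? this.mainSession;
  }

  // Step 2: record the move and tell the client to switch sessions
  move(userId, targetSession) {
    if (!this.sessions.has(targetSession)) {
      throw new Error(`Unknown session: ${targetSession}`);
    }
    if (this.locationOf(userId) === targetSession) return;
    this.locations.set(userId, targetSession);
    this.notify(userId, targetSession);
  }

  // Step 3: custom logic, e.g. send everyone back and drop the rooms
  closeRooms() {
    for (const userId of [...this.locations.keys()]) {
      this.move(userId, this.mainSession);
    }
    this.sessions = new Set([this.mainSession]);
  }
}
```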

See: https://developers.zoom.us/blog/build-breakout-rooms-for-video-sdk/

---

## Resources

- **Web SDK Docs**: https://developers.zoom.us/docs/meeting-sdk/web/
- **iOS SDK Docs**: https://developers.zoom.us/docs/meeting-sdk/ios/
- **Android SDK Docs**: https://developers.zoom.us/docs/meeting-sdk/android/
- **REST API - Meetings**: https://developers.zoom.us/docs/api/rest/reference/zoom-api/methods/#tag/Meetings
- **Developer Forum**: https://devforum.zoom.us/
