# Zoom Meeting SDK Environment Variables

## Standard `.env` keys

| Variable | Required | Used for | Where to find |
| --- | --- | --- | --- |
| `ZOOM_SDK_KEY` | Yes | Identifies your app as the issuer of the Meeting SDK signature | Zoom Marketplace -> Meeting SDK app -> App Credentials |
| `ZOOM_SDK_SECRET` | Yes | Secret used to generate the Meeting SDK signature | Zoom Marketplace -> Meeting SDK app -> App Credentials |
| `ZOOM_MEETING_NUMBER` | Per flow | Number of the meeting to join or start | Zoom meeting invite, Zoom web portal, or Meetings API |
| `ZOOM_MEETING_PASSWORD` | If the meeting has a passcode | Meeting passcode | Zoom meeting invite or Meetings API |
| `ZOOM_ROLE` | Conditional | Signature role (`0` attendee, `1` host) | Set by your app logic |
| `ZOOM_ZAK` | Host flows only | Zoom Access Key (ZAK) token that authorizes the host to start a meeting | Generate via the Zoom REST API user token endpoint |
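
The `Required` column can be checked at server startup so a misconfigured deployment fails early. This is a minimal sketch: the `find_env_problems` helper and the `"join"`/`"start"` flow names are hypothetical, and it assumes both flows read the meeting number from the environment.

```python
from typing import List, Mapping


def find_env_problems(env: Mapping[str, str], flow: str) -> List[str]:
    """Hypothetical helper: list missing or invalid variables for a flow."""
    if flow not in ("join", "start"):  # hypothetical flow names
        raise ValueError(f"unknown flow: {flow}")

    # Assumption: both flows take the meeting number from the environment.
    required = ["ZOOM_SDK_KEY", "ZOOM_SDK_SECRET", "ZOOM_MEETING_NUMBER"]
    if flow == "start":
        required.append("ZOOM_ZAK")  # host flows only

    # Unset and empty values both count as missing.
    problems = [f"missing {name}" for name in required if not env.get(name)]

    # ZOOM_ROLE is not required here, but must be 0 or 1 when it is set.
    role = env.get("ZOOM_ROLE")
    if role is not None and role not in ("0", "1"):
        problems.append("ZOOM_ROLE must be 0 or 1")
    return problems


# Placeholder values for illustration only.
example_env = {
    "ZOOM_SDK_KEY": "placeholder-key",
    "ZOOM_SDK_SECRET": "placeholder-secret",
    "ZOOM_MEETING_NUMBER": "123456789",
}
print(find_env_problems(example_env, "join"))   # []
print(find_env_problems(example_env, "start"))  # ['missing ZOOM_ZAK']
```

In a real server, pass `os.environ` as `env`. `ZOOM_MEETING_PASSWORD` is not checked because the need for it depends on the meeting.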

## Runtime-only values

- `MEETING_SDK_JWT` (generated signature)

Generate the signature server-side, where `ZOOM_SDK_SECRET` is stored, and give it a short expiry.

## Notes

- Never expose `ZOOM_SDK_SECRET` in frontend or mobile clients; anyone who extracts it can generate valid signatures for your app.
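
One way to enforce this is to build the client response from an explicit allowlist instead of copying the environment. In this sketch, the `build_client_payload` helper and the response field names are hypothetical, and the set of fields a client needs is an assumption.

```python
from typing import Dict, Mapping

# Assumed allowlist: environment variable -> hypothetical response field.
# ZOOM_SDK_SECRET is deliberately absent.
CLIENT_FIELDS = {
    "ZOOM_SDK_KEY": "sdkKey",
    "ZOOM_MEETING_NUMBER": "meetingNumber",
    "ZOOM_MEETING_PASSWORD": "password",
}


def build_client_payload(
    env: Mapping[str, str], signature: str, is_host: bool = False
) -> Dict[str, str]:
    """Hypothetical helper: return only the values a client may receive."""
    payload = {field: env[name] for name, field in CLIENT_FIELDS.items() if name in env}
    payload["signature"] = signature  # the generated MEETING_SDK_JWT
    if is_host and "ZOOM_ZAK" in env:
        payload["zak"] = env["ZOOM_ZAK"]  # host flows only
    return payload


# Placeholder values for illustration only.
server_env = {
    "ZOOM_SDK_KEY": "placeholder-key",
    "ZOOM_SDK_SECRET": "placeholder-secret",
    "ZOOM_MEETING_NUMBER": "123456789",
    "ZOOM_ZAK": "placeholder-zak",
}
print(sorted(build_client_payload(server_env, "placeholder-jwt")))
# ['meetingNumber', 'sdkKey', 'signature']
```

With an allowlist, a secret added to the environment later stays on the server unless someone adds it to the list on purpose.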

## Platform-specific references

- Android: [../android/references/environment-variables.md](../android/references/environment-variables.md)
- iOS: [../ios/references/environment-variables.md](../ios/references/environment-variables.md)
- macOS: [../macos/references/environment-variables.md](../macos/references/environment-variables.md)
- Unreal: [../unreal/references/environment-variables.md](../unreal/references/environment-variables.md)
