---
title: "Forum-Derived Top Questions (Meeting SDK)"
---

# Forum-Derived Top Questions (Meeting SDK)

Use this as a high-signal checklist of what developers repeatedly ask about the **Zoom Meeting SDK** (Web, Mobile, Desktop, Linux).

## Fast Routing Questions (Ask First)

- Platform: **Web** vs **Android/iOS** vs **Windows/macOS** vs **Linux headless**
- Web integration: **Client View (CDN + `ZoomMtg`)** vs **Component View (npm + `ZoomMtgEmbedded`)**
- Join type: **join** as participant vs **start** as host
- Auth inputs you have: `sdkKey`, `sdkSecret` (server only), `meetingNumber`, `role`, `zak` (if starting as host), `passcode`
- Exact error: full error code/message + SDK version
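
The join-type and auth-input questions above can be turned into a quick completeness check. This is a minimal sketch: `Intake` and `missingAuthInputs` are hypothetical names (not part of any Zoom SDK), and it assumes `passcode` is optional because not every meeting has one.

```typescript
// Hypothetical intake shape; field names mirror the auth inputs listed above.
// sdkSecret is deliberately absent: it stays on the server.
type Intake = {
  action: "join" | "start";
  sdkKey?: string;
  meetingNumber?: string;
  role?: number;
  zak?: string;
  passcode?: string; // assumption: optional, depends on the meeting
};

// Hypothetical helper: returns the inputs still needed for this action.
function missingAuthInputs(intake: Intake): string[] {
  const required: (keyof Intake)[] = ["sdkKey", "meetingNumber", "role"];
  if (intake.action === "start") {
    required.push("zak"); // starting as host also needs a ZAK
  }
  // Compare explicitly so that a role of 0 is not treated as missing.
  return required.filter(
    (key) => intake[key] === undefined || intake[key] === "",
  );
}
```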

## Signatures (Most Common Root Cause)

- **Generate the signature server-side only** (never expose the SDK Secret in browser or mobile client code).
- Use the right payload fields:
  - `sdkKey`, `mn` (meeting number), `role`, `iat`, `exp`, `tokenExp`
- Typical mistakes:
  - Wrong meeting number format (non-digits; strip formatting)
  - `exp` too long/short, or client/server clock skew
  - Mixing Meeting SDK signature with REST API OAuth/JWT app-type tokens (different things)
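
A minimal server-side sketch (Node.js) that builds the payload fields above into a signed JWT. The HS256 algorithm, the role values (`0` participant, `1` host), the 30-second backdate, and the two-hour lifetime are assumptions to check against the docs for your SDK version; `createMeetingSdkSignature` is a hypothetical helper.

```typescript
import { Buffer } from "node:buffer";
import { createHmac } from "node:crypto";

// Serializes a JWT segment as base64url-encoded JSON.
function encodeSegment(value: object): string {
  return Buffer.from(JSON.stringify(value)).toString("base64url");
}

// Hypothetical helper; run it on the server only, since it needs the SDK Secret.
function createMeetingSdkSignature(
  sdkKey: string,
  sdkSecret: string,
  meetingNumber: string,
  role: 0 | 1, // assumption: 0 = participant, 1 = host
  nowSeconds: number = Math.floor(Date.now() / 1000),
): string {
  const mn = meetingNumber.replace(/\D/g, ""); // keep digits only
  if (mn === "") {
    throw new Error("meetingNumber contains no digits");
  }
  const iat = nowSeconds - 30; // assumption: small backdate absorbs clock skew
  const exp = iat + 2 * 60 * 60; // assumption: two hours is an accepted lifetime

  const header = { alg: "HS256", typ: "JWT" }; // assumption: HS256
  const payload = { sdkKey, mn, role, iat, exp, tokenExp: exp };
  const signingInput = `${encodeSegment(header)}.${encodeSegment(payload)}`;
  const mac = createHmac("sha256", sdkSecret)
    .update(signingInput)
    .digest("base64url");
  return `${signingInput}.${mac}`;
}
```

Note that `iat` and `exp` are in seconds, not milliseconds; passing `Date.now()` directly puts both far in the future.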

## Web SDK: Client View vs Component View Confusion

- **Client View (CDN)** uses `ZoomMtg.*` callback style.
- **Component View (npm)** uses `ZoomMtgEmbedded.createClient()` with promise-based APIs.
- When a question is about “hide UI”, “toolbar”, “meeting info”, first confirm which view they are using:
  - Some UI changes are only possible in **one** of the views, or not supported at all.
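
To show the callback vs promise difference side by side, here is a sketch that gives both views the same promise-returning join call. The two API types are partial, hypothetical stand-ins for `ZoomMtg` and the object returned by `ZoomMtgEmbedded.createClient()`, and the SDK is assumed to be initialized already.

```typescript
// Hypothetical app-level parameters shared by both views.
type JoinParams = {
  signature: string;
  sdkKey: string;
  meetingNumber: string;
  userName: string;
  passcode: string;
};
type CommonOptions = Omit<JoinParams, "passcode">;

// Partial shape of ZoomMtg (Client View): callbacks, `passWord`.
type ClientViewApi = {
  join(
    options: CommonOptions & {
      passWord: string;
      success: (result: unknown) => void;
      error: (reason: unknown) => void;
    },
  ): void;
};

// Partial shape of the Component View client: promise, `password`.
type ComponentViewClient = {
  join(options: CommonOptions & { password: string }): Promise<unknown>;
};

// Wraps the success/error callbacks in a promise.
function joinClientView(api: ClientViewApi, params: JoinParams): Promise<unknown> {
  const { passcode, ...common } = params;
  return new Promise((resolve, reject) => {
    api.join({ ...common, passWord: passcode, success: resolve, error: reject });
  });
}

// Already promise-based, so only the passcode field is renamed.
function joinComponentView(
  client: ComponentViewClient,
  params: JoinParams,
): Promise<unknown> {
  const { passcode, ...common } = params;
  return client.join({ ...common, password: passcode });
}
```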

## “Hide Meeting Password / Invite URL / Meeting Info”

Common ask: “How do I hide passcode / meeting info / invite URL in Meeting SDK?”

What to cover in answers:
- What the SDK supports (official flags/APIs) vs what it does not.
- If the goal is “don’t leak the passcode”, the most reliable approach is usually to:
  - Use meeting settings that reduce exposure, and avoid displaying the passcode in your own UI
  - Avoid logging it client-side
  - Skip rendering invite UI where you control that surface (Component View)
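
One way to keep the passcode out of client-side logs is to redact before logging. A minimal sketch with hypothetical helpers; the list of sensitive keys and the `pwd` query parameter on invite URLs are assumptions, and only top-level keys are handled.

```typescript
// Assumption: these lowercase key names cover the secrets in your join options.
const SENSITIVE_KEYS = new Set(["passcode", "password", "signature", "zak"]);

// Hypothetical helper: returns a shallow copy that is safer to log.
function redactForLog(options: Record<string, unknown>): Record<string, unknown> {
  const safe: Record<string, unknown> = {};
  for (const key of Object.keys(options)) {
    // Lowercasing makes `passWord` match `password`.
    safe[key] = SENSITIVE_KEYS.has(key.toLowerCase()) ? "[redacted]" : options[key];
  }
  return safe;
}

// Hypothetical helper. Assumption: invite URLs carry the passcode in `pwd`.
function stripPasscodeFromUrl(inviteUrl: string): string {
  const url = new URL(inviteUrl);
  url.searchParams.delete("pwd");
  return url.toString();
}
```

This only covers your own logs and UI; it does not change what the SDK itself renders.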

## Join Failures and Timeouts (Web)

Common asks:
- “Join meeting failed”
- “Joining meeting timeout”
- “Browser doesn’t support gallery view”

Checklist:
- Confirm `crossOriginIsolated` is `true` and `SharedArrayBuffer` is available (if using features that need it)
- Confirm the page is served over HTTPS with the correct COOP/COEP headers (when required)
- Confirm ad blockers, CSP rules, or corporate proxies aren’t blocking Zoom assets
- Confirm the passcode field casing (Client View uses `passWord`; Component View uses `password`)
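
The HTTPS and isolation items in the checklist can be checked before calling join. This sketch uses standard browser globals plus one common COOP/COEP header pair; the helper names are hypothetical, and `SharedArrayBuffer` is required for sending 720p video, gallery view, virtual backgrounds and background noise suppression.

```typescript
// One standard header pair that opts a page into cross-origin isolation.
// The server hosting the page sends these on the HTML response.
const ISOLATION_HEADERS: Record<string, string> = {
  "Cross-Origin-Opener-Policy": "same-origin",
  "Cross-Origin-Embedder-Policy": "require-corp",
};

// Hypothetical snapshot type, kept separate so the check is easy to test.
type BrowserEnv = {
  isSecureContext: boolean;
  crossOriginIsolated: boolean;
  hasSharedArrayBuffer: boolean;
};

// Reads the standard globals; anything undefined is treated as false.
function readBrowserEnv(): BrowserEnv {
  const g = globalThis as unknown as Record<string, unknown>;
  return {
    isSecureContext: g.isSecureContext === true,
    crossOriginIsolated: g.crossOriginIsolated === true,
    hasSharedArrayBuffer: g.SharedArrayBuffer !== undefined,
  };
}

// Hypothetical helper: lists one message per failed precondition.
function preflightProblems(env: BrowserEnv): string[] {
  const problems: string[] = [];
  if (!env.isSecureContext) {
    problems.push("Not a secure context: serve the page over HTTPS");
  }
  if (!env.crossOriginIsolated) {
    const names = Object.keys(ISOLATION_HEADERS).join(", ");
    problems.push(`Not cross-origin isolated: check ${names}`);
  }
  if (!env.hasSharedArrayBuffer) {
    problems.push("SharedArrayBuffer is unavailable");
  }
  return problems;
}
```

Call `preflightProblems(readBrowserEnv())` in the page. Be aware that `require-corp` blocks cross-origin resources that do not opt in through CORS or `Cross-Origin-Resource-Policy`, so adding it can break other third-party assets.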

## Captions / Transcript UI

Common asks:
- Enabling captions
- The transcript still shows after captions are hidden

Answer pattern:
- Separate “what the host/account policy controls” from “what SDK UI controls”
- Call out constraints: some transcript/caption behaviors are server-side policy and not fully suppressible from SDK UI alone

## Waiting Room and Admission Flow

Common asks:
- Enabling/disabling waiting room
- Notifications and UI behavior

Answer pattern:
- Distinguish meeting settings (host/account) from SDK client behavior
- If the goal is “auto-admit” or “control admission”, you likely need host controls (and sometimes the REST API) rather than SDK UI changes alone
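
As an illustration of changing the meeting setting rather than the SDK UI, a server-side sketch (Node.js 18+ for global `fetch`). The endpoint `PATCH https://api.zoom.us/v2/meetings/{meetingId}` and the `settings.waiting_room` field are assumptions to verify against the REST API reference, and both helpers are hypothetical.

```typescript
// Hypothetical helper: builds the request without sending it.
// Assumption: endpoint path and `settings.waiting_room` field name.
function buildWaitingRoomUpdate(
  meetingId: string,
  accessToken: string, // REST API OAuth token, not the Meeting SDK signature
  enabled: boolean,
) {
  return {
    url: `https://api.zoom.us/v2/meetings/${encodeURIComponent(meetingId)}`,
    init: {
      method: "PATCH",
      headers: {
        Authorization: `Bearer ${accessToken}`,
        "Content-Type": "application/json",
      },
      body: JSON.stringify({ settings: { waiting_room: enabled } }),
    },
  };
}

// Hypothetical helper: sends the request and throws on a non-2xx status.
async function setWaitingRoom(
  meetingId: string,
  accessToken: string,
  enabled: boolean,
): Promise<void> {
  const { url, init } = buildWaitingRoomUpdate(meetingId, accessToken, enabled);
  const response = await fetch(url, init);
  if (!response.ok) {
    throw new Error(`Meeting update failed with HTTP ${response.status}`);
  }
}
```

An account-level policy may still take precedence over the per-meeting value, so check both.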

## Raw Data / Raw Recording

Common asks:
- Start raw recording fails (permissions)
- Raw data availability varies by platform

Answer pattern:
- Always ask for the platform and SDK variant, and whether the developer is using raw-data APIs supported on that platform
- If the failure is permission-related:
  - Confirm required entitlements/features
  - Confirm app and OS permissions

## Performance: “Save CPU”, Gallery View, Low-End Devices

Common asks:
- Gallery view availability
- High CPU usage

Checklist:
- Reduce the number of subscribed video streams, or lower their quality, where supported
- Ensure you’re not rendering unnecessary DOM/video elements (Component View)
- Confirm the device/browser constraints (some limits are expected on low-end devices)
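
Where the platform lets you choose which videos to show, the stream-reduction step can be sketched as a cap plus a priority order. Everything here is hypothetical app-side logic: the `Participant` shape, the core-count thresholds, and ranking by most recent speaker are assumptions, not SDK APIs.

```typescript
// Hypothetical app-side view of a participant.
type Participant = { userId: number; videoOn: boolean; lastSpokeAt: number };

// Assumed thresholds; tune them by measuring on your target devices.
// In a browser, `cores` could come from navigator.hardwareConcurrency.
function maxVideoTiles(cores: number): number {
  if (cores <= 2) return 1;
  if (cores <= 4) return 4;
  return 9;
}

// Keeps participants with video on, most recent speakers first, up to `limit`.
function pickVisibleTiles(participants: Participant[], limit: number): number[] {
  return participants
    .filter((p) => p.videoOn) // filter() copies, so sort() leaves the input intact
    .sort((a, b) => b.lastSpokeAt - a.lastSpokeAt)
    .slice(0, limit)
    .map((p) => p.userId);
}
```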

