# Meeting SDK (iOS) Pointers

Use this page as a quick starting point for iOS Meeting SDK questions before moving on to the detailed iOS references.

Start here:
- [../ios/SKILL.md](../ios/SKILL.md)

## Common Forum Questions

- How do I initialize the iOS Meeting SDK?
- What permissions/entitlements do I need for camera/mic?
- How do I customize the UI instead of using the default UI?
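
For the camera/mic question, iOS requires the `NSCameraUsageDescription` and `NSMicrophoneUsageDescription` keys in `Info.plist` before an app can request access. The following is a minimal sketch of a pre-flight check for those two keys, not part of the Meeting SDK. The helper name `missing_usage_keys` and the sample plist are hypothetical, and your SDK version may need additional keys or entitlements that this check does not cover.

```python
import plistlib

# Standard iOS usage-description keys for camera and microphone access.
# Assumption: only these two are checked; the SDK may need more.
REQUIRED_KEYS = ("NSCameraUsageDescription", "NSMicrophoneUsageDescription")


def missing_usage_keys(plist_bytes):
    """Hypothetical helper: return required keys that are absent or blank."""
    info = plistlib.loads(plist_bytes)  # accepts XML or binary plists
    return [key for key in REQUIRED_KEYS if not str(info.get(key, "")).strip()]


# Hypothetical Info.plist that declares the camera key but omits the mic key.
sample = plistlib.dumps({"NSCameraUsageDescription": "Used for meeting video."})
print(missing_usage_keys(sample))  # ['NSMicrophoneUsageDescription']
```

Run the check against the `Info.plist` inside the built app bundle, since Xcode can generate these keys from build settings rather than from a checked-in file.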

## Practical Guidance

- Start with the default UI, and move to a custom UI only after basic join/start works.
- Confirm the camera/mic permission flows work, both when access is granted and when it is denied.
- When debugging join failures, capture:
  - SDK version
  - init/join return codes
  - whether the join call received the meeting number or the meeting UUID (the two are easy to confuse)
- Use [../ios/references/ios-reference-map.md](../ios/references/ios-reference-map.md) to confirm the current API surface before assuming a wrapper or sample app matches it.
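
The join-failure checklist above can be collected into one small record. This is a minimal sketch, assuming a meeting number is all digits (optionally grouped with spaces) and a meeting UUID is not. The function names, field names, and sample values are hypothetical and are not Meeting SDK APIs or real return codes.

```python
import re


def looks_like_meeting_number(value):
    """Heuristic (assumption): digits only once spaces are removed."""
    return re.fullmatch(r"[0-9]+", value.replace(" ", "")) is not None


def join_failure_report(sdk_version, init_code, join_code, meeting_id):
    """Hypothetical helper: bundle the details worth capturing."""
    return {
        "sdk_version": sdk_version,
        "init_code": init_code,
        "join_code": join_code,
        # Record only the kind of identifier, not the identifier itself.
        "id_is_meeting_number": looks_like_meeting_number(meeting_id),
    }


# Placeholder values: a non-numeric ID suggests a UUID was passed by mistake.
report = join_failure_report("x.y.z", 0, 1, "exampleUUID+/==")
print(report["id_is_meeting_number"])  # False
```

Keeping the raw identifier out of the record makes it safer to paste into a forum post while still exposing a number/UUID mix-up.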

## Next

- [android.md](android.md) for Android equivalents.
- [authorization.md](authorization.md) and [signature-playbook.md](signature-playbook.md) for auth/signature concepts shared across platforms.
