# Meeting SDK (macOS) Pointers

Stable entry point for macOS Meeting SDK questions.

Start here:
- [../macos/SKILL.md](../macos/SKILL.md)

Common question patterns:
- How do I choose between the default UI and a custom UI?
- How do I handle start/join flows with host privileges?
- Which service/controller delegates must be registered first?

Practical guidance:
- Validate the default UI join path before building a custom UI.
- Confirm that auth succeeds and that the signature and role match the intended action before attempting host actions.
- Use [../macos/references/macos-reference-map.md](../macos/references/macos-reference-map.md) for API discovery and to check for API drift when upgrading the SDK.
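
The signature and role check can be sketched as a small diagnostic script that runs outside the app. This is a minimal sketch, assuming the signature is a JWT with an `exp` claim and an optional `role` claim (`1` meaning host), and that starting as host needs a separate host token. The claim names, the role value, and the helpers `decode_jwt_payload` and `preflight` are assumptions for illustration, not SDK APIs; confirm them against the current Zoom docs.

```python
import base64
import json
import time

# Assumption: a "role" claim of 1 means host. Verify against the current Zoom docs.
ROLE_HOST = 1


def decode_jwt_payload(token):
    """Hypothetical helper: return JWT claims WITHOUT verifying the signature."""
    segments = token.split(".")
    if len(segments) != 3:
        raise ValueError("expected header.payload.signature")
    # JWT segments are base64url with padding stripped, so restore the padding.
    payload = segments[1] + "=" * (-len(segments[1]) % 4)
    return json.loads(base64.urlsafe_b64decode(payload))


def preflight(token, wants_host, host_token=None, now=None):
    """Hypothetical helper: list problems to fix before a start/join attempt."""
    claims = decode_jwt_payload(token)
    now = time.time() if now is None else now
    problems = []

    # A missing "exp" defaults to 0, so it is reported the same as an expired one.
    if claims.get("exp", 0) <= now:
        problems.append("signature expired or missing exp")

    if wants_host:
        # Assumption: "role" is optional, so only flag an explicit non-host value.
        role = claims.get("role")
        if role is not None and int(role) != ROLE_HOST:
            problems.append("role claim is not host")
        # Assumption: starting as host needs a separate host token.
        if not host_token:
            problems.append("host token missing")

    return problems
```

An empty list only means these local checks passed. The script does not verify the JWT signature, so the SDK's own auth result remains the source of truth.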
