---
title: "Multiple Meetings and Multiple Instances"
---

# Multiple Meetings and Multiple Instances

Common forum question: “How do I attend two meeting rooms at the same time?”

## Core Constraint

In most integrations, a single Meeting SDK client instance is designed to hold **one active meeting session at a time**.

If you need “two meetings at once”, you typically need **two separate instances**, often running in separate processes, browser contexts, or devices.
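
A minimal sketch of this constraint, assuming a hypothetical `MeetingClient` wrapper. The class, its methods, `join_all`, and the choice to raise an error on a second join are illustrative assumptions, not Meeting SDK APIs or documented SDK behavior.

```python
from typing import Optional


class MeetingClient:
    """Hypothetical stand-in for one SDK client instance (not a Zoom API)."""

    def __init__(self) -> None:
        # One slot only: an instance tracks at most one active meeting.
        self.active_meeting: Optional[str] = None

    def join(self, meeting_id: str) -> None:
        # Assumption: a second join is rejected until the first meeting is left.
        if self.active_meeting is not None:
            raise RuntimeError(f"already in meeting {self.active_meeting}")
        self.active_meeting = meeting_id

    def leave(self) -> None:
        # Free the slot so this instance can join another meeting.
        self.active_meeting = None


def join_all(meeting_ids: list[str]) -> dict[str, MeetingClient]:
    """Hypothetical helper: create one client instance per meeting."""
    clients = {}
    for meeting_id in meeting_ids:
        client = MeetingClient()
        client.join(meeting_id)
        clients[meeting_id] = client
    return clients
```

One instance can attend meetings one after another (join, leave, join), but not in parallel. With a real SDK, a second object in the same process may not count as a separate instance.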

## Practical Options (What Usually Works)

- **Two devices** (simplest operationally)
- **Two separate processes** (desktop apps)
- **Two separate browser profiles/containers** (web), if supported by the environment
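
The separate-process option can be sketched as a launcher that starts one worker per meeting, each with its own data directory. The worker body, `run_isolated`, and the `MEETING_ID` / `PROFILE_DIR` environment variables are hypothetical; a real worker would initialize the SDK and join the meeting instead of printing its settings.

```python
import json
import os
import subprocess
import sys
from pathlib import Path

# Placeholder worker (assumption): reports its PID and settings as JSON.
WORKER_SOURCE = """
import json, os
print(json.dumps({
    "pid": os.getpid(),
    "meeting": os.environ["MEETING_ID"],
    "profile": os.environ["PROFILE_DIR"],
}))
"""


def run_isolated(meeting_ids: list[str], base_dir: Path) -> list[dict]:
    """Hypothetical helper: run one worker process per meeting."""
    procs = []
    for index, meeting_id in enumerate(meeting_ids):
        # Give each instance its own directory so on-disk state is not shared.
        profile_dir = base_dir / f"instance-{index}"
        profile_dir.mkdir(parents=True, exist_ok=True)
        # MEETING_ID and PROFILE_DIR are hypothetical variable names.
        env = {**os.environ, "MEETING_ID": meeting_id, "PROFILE_DIR": str(profile_dir)}
        # Popen returns without waiting, so all workers start before any is awaited.
        procs.append(subprocess.Popen(
            [sys.executable, "-c", WORKER_SOURCE],
            env=env, stdout=subprocess.PIPE, text=True,
        ))

    results = []
    for proc in procs:
        # Wait for each worker and parse its report.
        output, _ = proc.communicate()
        if proc.returncode != 0:
            raise RuntimeError(f"worker exited with code {proc.returncode}")
        results.append(json.loads(output))
    return results
```

The same pattern can apply on the web by launching each browser with its own profile directory (for example, Chromium's `--user-data-dir` flag), if the environment allows it.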

## What to Clarify

- Platform (Web vs Windows/macOS vs Android/iOS vs Linux)
- Whether you need:
  - concurrent audio/video in both meetings, or
  - only to monitor/view one meeting while connected to the other
- Any compliance constraints (recording, transcription, etc.)
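
These answers can be mapped to the practical options with a small triage sketch. `Requirements`, `suggest`, and the ranking rules are assumptions for illustration: Linux is treated as a desktop platform, mobile falls back to two devices, and concurrent audio/video ranks two devices first.

```python
from dataclasses import dataclass

TWO_DEVICES = "two devices"
DESKTOP = {"windows", "macos", "linux"}  # Assumption: Linux counts as desktop.
MOBILE = {"android", "ios"}


@dataclass(frozen=True)
class Requirements:
    """Hypothetical record of the clarifying answers."""
    platform: str
    concurrent_av: bool
    compliance: tuple[str, ...] = ()


def suggest(req: Requirements) -> tuple[list[str], list[str]]:
    """Return (options in preference order, follow-up checks)."""
    platform = req.platform.lower()
    if platform == "web":
        options = ["separate browser profiles/containers", TWO_DEVICES]
    elif platform in DESKTOP:
        options = ["separate processes", TWO_DEVICES]
    elif platform in MOBILE:
        # Assumption: no practical second instance on the same mobile device.
        options = [TWO_DEVICES]
    else:
        raise ValueError(f"unknown platform: {req.platform}")

    # Assumption: sharing one microphone/camera is awkward, so move two devices first.
    if req.concurrent_av:
        options.sort(key=lambda option: option != TWO_DEVICES)

    # Compliance items do not change the ranking; each becomes a follow-up check.
    follow_ups = [f"check {item} rules for both meetings" for item in req.compliance]
    return options, follow_ups
```

For example, `suggest(Requirements("Web", True, ("recording",)))` ranks two devices ahead of separate browser profiles and adds one follow-up check for recording.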

