---
title: "Meeting SDK Signature Playbook"
---

# Meeting SDK Signature Playbook

Most “join failed” issues come down to a badly generated signature or join inputs that do not match what was signed.

## Rules

1. **Generate signatures server-side only**. Never ship the SDK Secret to the browser/app.
2. `meetingNumber` must be digits only (no spaces or dashes).
3. `role` must match what you are doing:
   - `0` = join as attendee
   - `1` = start as host
4. Keep `iat/exp` reasonable and account for clock skew (server time matters).
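
Rules 2 to 4 can be enforced on the server before anything is signed. This is a minimal sketch: `prepare_claims` is a hypothetical helper, and the 30-second skew allowance and 2-hour lifetime are assumed values, so check them against the limits in the current Zoom docs.

```python
import re
import time

ROLE_ATTENDEE = 0  # join as attendee
ROLE_HOST = 1      # start as host

SKEW_SECONDS = 30          # assumption: backdate iat to tolerate clock skew
TTL_SECONDS = 2 * 60 * 60  # assumption: 2-hour signature lifetime


def prepare_claims(meeting_number, role, now=None):
    """Hypothetical helper: validate inputs and compute the time claims."""
    # Users often paste numbers like "123 456 7890"; drop spaces and dashes.
    mn = re.sub(r"[\s-]", "", meeting_number)
    if not re.fullmatch(r"[0-9]+", mn):
        raise ValueError("meetingNumber must be digits only")
    if role not in (ROLE_ATTENDEE, ROLE_HOST):
        raise ValueError("role must be 0 (attendee) or 1 (host)")

    # Use server time unless a timestamp is injected (useful in tests).
    now = int(time.time()) if now is None else now
    iat = now - SKEW_SECONDS
    return {"mn": mn, "role": role, "iat": iat, "exp": iat + TTL_SECONDS}
```

Pass the same normalized `mn` to the client so the value it joins with matches the value that was signed.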

## Required Payload Fields (Common Pattern)

The signature is a JWT signed with the SDK Secret. Its payload typically includes:

- `sdkKey`
- `mn` (meeting number)
- `role`
- `iat`, `exp`, `tokenExp` (Unix timestamps, in seconds)

If the developer is mixing in REST API OAuth tokens or Marketplace JWT app-type tokens, stop and clarify: those are **not** Meeting SDK signatures.
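
One quick way to spot a mixed-up token is to decode its payload and look for the fields listed in this section. The sketch assumes that field list applies to the developer’s SDK version, and `missing_signature_fields` is a hypothetical helper. It is a heuristic and does not verify the signature.

```python
import base64
import json

# Assumption: the common field set; it may differ across SDK versions.
EXPECTED_FIELDS = ["sdkKey", "mn", "role", "iat", "exp", "tokenExp"]


def missing_signature_fields(token):
    """Hypothetical helper: list expected fields absent from a token's payload."""
    parts = token.split(".")
    if len(parts) != 3:
        return list(EXPECTED_FIELDS)  # not shaped like a signed JWT at all
    try:
        # Restore the base64 padding that JWT encoding strips.
        segment = parts[1] + "=" * (-len(parts[1]) % 4)
        payload = json.loads(base64.urlsafe_b64decode(segment))
    except ValueError:
        return list(EXPECTED_FIELDS)  # payload is not base64-encoded JSON
    if not isinstance(payload, dict):
        return list(EXPECTED_FIELDS)
    return [field for field in EXPECTED_FIELDS if field not in payload]
```

A token missing most of these fields is likely a different token type rather than a malformed signature.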

## Common Failure Modes

- **Invalid signature**:
  - signed with the wrong SDK Secret
  - wrong `mn` format (anything other than digits)
  - expired `exp` or `tokenExp`
  - signed for `role=1` (host) but joining as an attendee, or vice versa
- **4003 Invalid Parameter** (common on Web “start” flows):
  - role mismatch or unmet host requirements (starting as host often requires a ZAK token)
- **Works locally but not in prod**:
  - different env vars or SDK Secret in prod
  - clock skew on the prod server
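
Most of these causes can be checked offline against a failing signature. A rough triage sketch, assuming the signature is a well-formed HS256 JWT with the common fields; `diagnose`, its parameters, and its messages are hypothetical and are not Zoom error output.

```python
import base64
import hashlib
import hmac
import json
import time


def _b64url_decode(segment):
    # Restore the base64 padding that JWT encoding strips.
    return base64.urlsafe_b64decode(segment + "=" * (-len(segment) % 4))


def diagnose(token, sdk_secret, meeting_number, role, has_zak=False, now=None):
    """Hypothetical helper: list likely causes of a failed join or start."""
    now = int(time.time()) if now is None else now
    header, body, signature = token.split(".")
    claims = json.loads(_b64url_decode(body))
    problems = []

    # Assumption: HS256. Recompute the MAC with the secret you expect.
    expected = hmac.new(
        sdk_secret.encode("utf-8"), f"{header}.{body}".encode("ascii"), hashlib.sha256
    ).digest()
    if not hmac.compare_digest(expected, _b64url_decode(signature)):
        problems.append("wrong secret")

    mn = str(claims.get("mn", ""))
    if not mn.isdigit() or mn != meeting_number:
        problems.append("mn malformed or mismatched")
    # A missing expiry claim defaults to 0 and is reported as expired.
    if min(claims.get("exp", 0), claims.get("tokenExp", 0)) <= now:
        problems.append("expired")
    if claims.get("role") != role:
        problems.append("role mismatch")
    if role == 1 and not has_zak:
        problems.append("host start without ZAK")
    if claims.get("iat", 0) > now:
        problems.append("iat in the future (clock skew)")
    return problems
```

Run it on a machine with a trusted clock and with the secret you expect prod to use; otherwise it will share the fault it is meant to find.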

## Web-Specific Gotcha: `passWord`

On Web Client View (`ZoomMtg.join`), the passcode key is `passWord` (capital W). If the meeting has a passcode and the key is missing or misnamed, the join fails in a way that looks like an authentication problem.
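
If your backend assembles the options that the page passes to `ZoomMtg.join` (an assumption about your setup), a small guard can catch the misnamed key before it reaches the browser. `check_passcode_key` and the list of lookalike names are hypothetical, and the check is meant for Client View only.

```python
# Assumption: common misspellings, compared case-insensitively.
LOOKALIKES = {"password", "passcode"}


def check_passcode_key(join_options, meeting_has_passcode):
    """Hypothetical helper: raise if the Client View passcode key is wrong."""
    misnamed = [
        key for key in join_options
        if key.lower() in LOOKALIKES and key != "passWord"
    ]
    if misnamed:
        raise ValueError(f"use 'passWord' (capital W), not {misnamed[0]!r}")
    # An absent or empty value is only a problem when a passcode is required.
    if meeting_has_passcode and not join_options.get("passWord"):
        raise ValueError("meeting has a passcode but 'passWord' is missing")
```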

