---
title: "Meeting SDK Triage Intake (What to Ask First)"
---

# Meeting SDK Triage Intake (What to Ask First)

Ask these questions first to turn a vague “Meeting SDK isn’t working” report into one you can answer.

## 1) Which SDK + Which Platform?

- Platform: `web` | `android` | `ios` | `react-native` | `electron` | `windows` | `macos` | `linux`
- Exact SDK package name and version (plus the Zoom client version, if relevant)

## 2) Web: Client View vs Component View

Ask explicitly which one they’re using:

- **Client View (CDN)**: uses `ZoomMtg.*` (callbacks)
- **Component View (npm)**: uses `ZoomMtgEmbedded.createClient()` (promises)

These have different APIs and different customization limitations.
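
A minimal sketch of how the two join calls differ in shape, which helps when reading a pasted snippet. It assumes the SDK object is already initialized and passed in by the caller. The `join()` method, the `signature` option, the `success` / `error` callback names, and the lowercase `password` key for Component View are assumptions to check against the SDK version in use; the wrapper function names are hypothetical.

```javascript
// Hypothetical wrapper for Client View: adapts the callback style to a promise.
// Assumption: ZoomMtg.join() accepts `success` and `error` callbacks.
function joinClientView(ZoomMtg, input) {
  return new Promise((resolve, reject) => {
    ZoomMtg.join({
      signature: input.signature,
      sdkKey: input.sdkKey,
      meetingNumber: input.meetingNumber,
      userName: input.userName,
      passWord: input.passcode, // capital W on Client View
      success: resolve,
      error: reject,
    });
  });
}

// Hypothetical wrapper for Component View.
// `client` is the object returned by ZoomMtgEmbedded.createClient().
// Assumption: client.join() returns a promise and expects `password`.
function joinComponentView(client, input) {
  return client.join({
    signature: input.signature,
    sdkKey: input.sdkKey,
    meetingNumber: input.meetingNumber,
    userName: input.userName,
    password: input.passcode,
  });
}
```

A snippet that mixes the two shapes (for example, `success` callbacks passed to a Component View client) suggests code copied from the other view’s samples.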

## 3) Join vs Start, and Role

- Are they **joining** as an attendee (`role=0`) or **starting** the meeting as host (`role=1`)?
- If starting as host, are they passing a **ZAK** (Zoom Access Key) where the platform/SDK flow requires one?
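
These two questions can be sketched as a consistency check on the answers. The function and its field names (`action`, `hasZak`, `zakRequired`) are hypothetical; `zakRequired` is left as an input because it depends on the platform and flow.

```javascript
// Hypothetical helper: returns follow-up notes, or [] if the answers agree.
function checkRole({ action, role, hasZak, zakRequired }) {
  const expectedRole = action === "start" ? 1 : 0; // host = 1, attendee = 0
  const followUps = [];
  // Compare as strings so that role "1" and role 1 are treated alike.
  if (String(role) !== String(expectedRole)) {
    followUps.push(`action "${action}" expects role=${expectedRole}, got role=${role}`);
  }
  if (action === "start" && zakRequired && !hasZak) {
    followUps.push("starting as host without a ZAK");
  }
  return followUps;
}

// One follow-up here: the role matches, but the ZAK is missing.
console.log(checkRole({ action: "start", role: 1, hasZak: false, zakRequired: true }));
```

Recording a yes/no `hasZak` instead of the token itself keeps the ZAK out of the support thread.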

## 4) Inputs (Copy/Paste)

Request the exact values and formats, with secrets redacted (the SDK secret used to sign the signature should never be shared):

- `meetingNumber` (digits only)
- `passcode` / `password` (on Web Client View, confirm they used the key name `passWord`, with a capital W)
- `userName`
- `sdkKey` (OK to share)
- signature generation code (server-side) and the payload fields used (`mn`, `role`, `iat`, `exp`, `tokenExp`)
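
A minimal Node.js sketch for comparing the signature payload with the join inputs, assuming the signature is a three-part JWT whose timestamps are in seconds since the epoch. The `inspectSignature` helper and the `1e11` milliseconds threshold are illustrative assumptions. It only decodes the payload; it does not verify the cryptographic signature.

```javascript
// Hypothetical helper: returns findings to follow up on, or [] if none.
function inspectSignature(signature, join, nowSec = Math.floor(Date.now() / 1000)) {
  const parts = signature.split(".");
  if (parts.length !== 3) return ["signature is not a three-part JWT"];

  let claims;
  try {
    claims = JSON.parse(Buffer.from(parts[1], "base64url").toString("utf8"));
  } catch {
    return ["payload is not valid JSON"];
  }
  if (claims === null || typeof claims !== "object") return ["payload is not an object"];

  const findings = [];
  if (!/^\d+$/.test(String(join.meetingNumber))) {
    findings.push("meetingNumber must be digits only");
  }
  for (const name of ["mn", "role", "iat", "exp", "tokenExp"]) {
    if (!(name in claims)) findings.push(`payload has no ${name}`);
  }
  if ("mn" in claims && String(claims.mn) !== String(join.meetingNumber)) {
    findings.push("mn does not match meetingNumber");
  }
  if ("role" in claims && String(claims.role) !== String(join.role)) {
    findings.push("role does not match the intended role");
  }
  for (const name of ["iat", "exp", "tokenExp"]) {
    // Assumption: values above 1e11 are milliseconds, e.g. a raw Date.now().
    if (claims[name] > 1e11) findings.push(`${name} looks like milliseconds`);
  }
  for (const name of ["exp", "tokenExp"]) {
    if (claims[name] <= nowSec) findings.push(`${name} is in the past`);
  }
  return findings;
}
```

An unexpired signature is still a credential, so it is safer to have the developer run this locally and paste only the findings.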

## 5) The Symptom

Pick one bucket:

- signature/auth: “Invalid signature”, “signature expired”, “invalid parameter”
- web environment: “Joining meeting timeout”, “organization disabled access”, “SharedArrayBuffer”, “gallery view”
- UI/customization: “hide meeting info”, “hide passcode/invite URL”, “remove buttons”
- media: “no audio/video”, “screen share problems”, “performance/CPU”
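
One rough way to pre-sort a report is a case-insensitive substring match on the phrases above. The `BUCKETS` table and `matchBuckets` helper are hypothetical, and some phrases are split or shortened for matching; real reports often use other wording.

```javascript
// Hypothetical lookup table built from the phrases in the buckets above.
const BUCKETS = {
  "signature/auth": ["invalid signature", "signature expired", "invalid parameter"],
  "web environment": [
    "joining meeting timeout",
    "organization disabled access",
    "sharedarraybuffer",
    "gallery view",
  ],
  "UI/customization": ["hide meeting info", "hide passcode", "invite url", "remove buttons"],
  media: ["no audio", "no video", "screen share", "performance", "cpu"],
};

// Returns every bucket with at least one phrase present in the report.
function matchBuckets(report) {
  const text = report.toLowerCase();
  return Object.keys(BUCKETS).filter((bucket) =>
    BUCKETS[bucket].some((phrase) => text.includes(phrase))
  );
}

console.log(matchBuckets("Join failed: Invalid signature").join(", ")); // signature/auth
```

Returning every match leaves the final choice of bucket to the person triaging; an empty or multi-bucket result means another question is needed.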

## 6) Minimal Repro + Logs

- Minimal steps to reproduce
- SDK logs (see `general/references/sdk-logs-troubleshooting.md`)
- On Web: browser and OS versions, console errors, and whether a corporate proxy or ad blocker is present
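
For Web reports, a small sketch like this can be pasted into the browser console on the page that hosts the SDK. It reads standard browser globals only; the `collectWebEnv` name and the choice of fields are assumptions.

```javascript
// Hypothetical helper: `scope` defaults to the page's global object.
function collectWebEnv(scope = globalThis) {
  return {
    userAgent: scope.navigator?.userAgent ?? "unknown", // browser + OS hints
    origin: scope.location?.origin ?? "unknown", // origin only, no query string
    isSecureContext: scope.isSecureContext === true,
    crossOriginIsolated: scope.crossOriginIsolated === true,
    hasSharedArrayBuffer: typeof scope.SharedArrayBuffer === "function",
  };
}

console.log(JSON.stringify(collectWebEnv(), null, 2));
```

The last two fields are relevant to “SharedArrayBuffer” reports. The snippet does not detect proxies or ad blockers, so ask about those directly.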

