# Meeting SDK - Troubleshooting

Common issues and solutions for the Meeting SDK.

## Overview

Covers join, authentication, video, and audio problems across all platforms, plus Web-specific layout and UI issues.

## Common Issues

### Join Meeting Failed

| Error | Possible Cause | Solution |
|-------|----------------|----------|
| Invalid signature | JWT is malformed or expired | Regenerate the signature server-side |
| Meeting not found | Invalid meeting number | Verify the meeting number and that the meeting exists |
| Wrong password | Supplied password does not match the meeting's | Check the password passed when joining |
| Meeting locked | Host locked the meeting | Ask the host to unlock it |
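
To tell a malformed signature from an expired one, you can decode the JWT payload locally. This is a minimal sketch, assuming the token carries a standard numeric `exp` claim (seconds since the epoch); `inspectSignature` is a hypothetical helper, not part of the SDK.

```typescript
type SignatureState = "malformed" | "expired" | "unexpired";

// Hypothetical helper: decodes the payload only, does NOT verify the signature.
function inspectSignature(
  token: string,
  nowSeconds: number = Math.floor(Date.now() / 1000),
): SignatureState {
  // A signed JWT has three dot-separated parts: header.payload.signature
  const parts = token.split(".");
  if (parts.length !== 3) return "malformed";

  try {
    // Convert base64url to base64; atob accepts input without padding.
    const base64 = parts[1].replace(/-/g, "+").replace(/_/g, "/");
    const payload = JSON.parse(atob(base64));
    // Assumption: the token has a numeric `exp` claim in seconds.
    if (typeof payload.exp !== "number") return "malformed";
    return payload.exp <= nowSeconds ? "expired" : "unexpired";
  } catch {
    // Invalid base64, invalid JSON, or a null payload.
    return "malformed";
  }
}
```

An `"unexpired"` result does not prove the token is valid: it may still have been signed with the wrong secret.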

**Note:** A result code of 0 often means success, not failure. Check the SDK's enum values (e.g., `SDKERR_SUCCESS = 0`) before treating it as an error.
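
A small sketch of comparing against the named success value instead of relying on truthiness. It assumes your platform's enum defines success as 0; the constant is redeclared locally for illustration, and `isSuccess` is a hypothetical helper.

```typescript
// Assumption: mirrors the SDK enum value; confirm it for your platform and version.
const SDKERR_SUCCESS = 0;

// Hypothetical helper: only an exact match counts as success.
// A check like `!code` would also accept null or undefined (no result at all).
function isSuccess(code: number | null | undefined): boolean {
  return code === SDKERR_SUCCESS;
}
```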

### Authentication Issues

| Issue | Possible Cause | Solution |
|-------|----------------|----------|
| Auth failed | Invalid credentials | Check the SDK Key and Secret |
| Token expired | JWT is past its expiry time | Generate a fresh signature |
| Signature invalid | JWT signed with the wrong secret | Verify the SDK Secret used for signing |
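
A minimal server-side (Node.js) sketch for generating a fresh signature and checking which secret signed a given token. HS256 signing, the claim names (`appKey`, `sdkKey`, `mn`, `role`, `tokenExp`), the role values, and the two-hour lifetime are assumptions to confirm against the Meeting SDK auth docs for your version; all helper names are hypothetical.

```typescript
import { createHmac } from "node:crypto";

// base64url-encode a JSON value for use as a JWT segment.
const encodeSegment = (value: object): string =>
  Buffer.from(JSON.stringify(value)).toString("base64url");

// HMAC-SHA256 over "header.payload" (assumption: the SDK expects HS256).
const signHs256 = (input: string, secret: string): string =>
  createHmac("sha256", secret).update(input).digest("base64url");

// Hypothetical helper. Run it on the server so the secret never reaches the client.
function createSignature(
  sdkKey: string,
  sdkSecret: string,
  meetingNumber: string,
  role: 0 | 1, // assumption: 0 = participant, 1 = host
): string {
  const iat = Math.floor(Date.now() / 1000) - 30; // backdated to tolerate clock skew
  const exp = iat + 2 * 60 * 60; // assumption: two-hour lifetime
  const header = encodeSegment({ alg: "HS256", typ: "JWT" });
  // Assumption: claim names; verify them against the current documentation.
  const payload = encodeSegment({
    appKey: sdkKey,
    sdkKey,
    mn: meetingNumber,
    role,
    iat,
    exp,
    tokenExp: exp,
  });
  return `${header}.${payload}.${signHs256(`${header}.${payload}`, sdkSecret)}`;
}

// Hypothetical debugging helper: was this token signed with `secret`?
function isSignedWith(token: string, secret: string): boolean {
  const parts = token.split(".");
  if (parts.length !== 3) return false;
  return signHs256(`${parts[0]}.${parts[1]}`, secret) === parts[2];
}
```

If `isSignedWith` returns `false` for the secret shown in your app credentials, the signing server is likely configured with a different secret.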

### No Video

| Issue | Possible Cause | Solution |
|-------|----------------|----------|
| Black screen | Camera permission denied | Request camera permission |
| Video not starting | Camera in use by another app | Close other apps using the camera |
| Poor quality | Low bandwidth | Check network bandwidth and stability |
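
On the Web, one way to separate "permission denied" from "camera in use" is to probe the camera with the browser's `getUserMedia` before joining. This sketch uses the standard browser API rather than the SDK; the helper names and messages are hypothetical, and browsers may differ in which error they report.

```typescript
// Hypothetical helper: maps standard getUserMedia error names to likely causes.
function explainCameraError(name: string): string {
  switch (name) {
    case "NotAllowedError":
      return "permission denied";
    case "NotReadableError":
      // Hardware or OS-level failure; often another app holds the camera.
      return "camera unavailable (possibly in use)";
    case "NotFoundError":
      return "no camera found";
    default:
      return `unexpected error: ${name}`;
  }
}

// Hypothetical helper: browser-only, requires a secure context (HTTPS or localhost).
async function probeCamera(): Promise<string> {
  try {
    const stream = await navigator.mediaDevices.getUserMedia({ video: true });
    // Release the camera so the SDK can open it afterwards.
    stream.getTracks().forEach((track) => track.stop());
    return "ok";
  } catch (err) {
    return explainCameraError((err as Error).name);
  }
}
```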

### No Audio

| Issue | Possible Cause | Solution |
|-------|----------------|----------|
| Can't hear others | Meeting audio not connected | Join meeting audio |
| Muted | User is muted | Check the mute state and unmute |
| Echo | No echo cancellation | Use headphones |

### Web-Specific Issues

| Issue | Possible Cause | Solution |
|-------|----------------|----------|
| SharedArrayBuffer error | Missing headers | Add COOP/COEP headers |
| Component not rendering | Wrong container | Check `zoomAppRoot` element |
| Toolbar/controls missing | Global CSS resets | Don't use `* { margin: 0; }` - scope styles to your app |
| Toolbar cropped/off-screen | Zoom UI exceeds viewport | Use `transform: scale(0.95)` on `#zmmtg-root` |
| `ZoomMtgEmbedded is undefined` | Using CDN but Component View API | CDN provides `ZoomMtg`, use npm for `ZoomMtgEmbedded` |
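
For the SharedArrayBuffer error, a quick check is whether the page response carries both cross-origin isolation headers. This sketch uses the standard COOP/COEP values; `missingIsolationHeaders` is a hypothetical helper.

```typescript
// Header values that enable cross-origin isolation.
const ISOLATION_HEADERS: Record<string, string[]> = {
  "Cross-Origin-Opener-Policy": ["same-origin"],
  "Cross-Origin-Embedder-Policy": ["require-corp", "credentialless"],
};

// Hypothetical helper: returns the headers that are absent or have another value.
function missingIsolationHeaders(headers: Headers): string[] {
  return Object.keys(ISOLATION_HEADERS).filter((name) => {
    // Drop parameters such as `; report-to="..."` before comparing.
    const value = (headers.get(name) ?? "").split(";")[0].trim();
    return !ISOLATION_HEADERS[name].includes(value);
  });
}
```

In the browser console, pass the headers from `await fetch(location.href)`, or simply check that `crossOriginIsolated` is `true`. The headers must be set on the HTML document itself, not only on script or asset responses.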

### Web: "Black Screen" After Join (UI Hidden Behind App)

If the meeting "joins" but you only see your app shell or a blank/black area, the Zoom UI may be rendered but **covered by your SPA layout**, modals, or fixed headers.

**This applies mostly to Client View**, and occasionally to Component View when your container is sized incorrectly or overlaid by another element.

Fix (Client View):

```css
/* Ensure the root container occupies the viewport and sits above your app shell. */
#zmmtg-root {
  position: fixed !important;
  top: 0 !important;
  left: 0 !important;
  right: 0 !important;
  bottom: 0 !important;
  width: 100vw !important;
  height: 100vh !important;
  z-index: 9999 !important;
}
```

If you still see a "black screen" after applying this fix, check these other causes:

- camera permission was denied, or video was never started
- your container is `display: none` or has `height: 0` (Component View)
- global CSS resets are breaking Zoom's layout
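
The layout-related causes (hidden, zero-sized, or covered container) can be checked with standard DOM APIs. A rough sketch, assuming you pass in `#zmmtg-root` or your `zoomAppRoot` element; the type and helper names are hypothetical.

```typescript
// Hypothetical snapshot of the container's layout state.
interface ContainerInfo {
  display: string;
  width: number;
  height: number;
  covered: boolean;
}

// Browser-only: reads the layout state of the Zoom container.
function readContainer(el: HTMLElement): ContainerInfo {
  const rect = el.getBoundingClientRect();
  // Topmost element at the container's center (null if that point is off-screen).
  const top = document.elementFromPoint(
    rect.left + rect.width / 2,
    rect.top + rect.height / 2,
  );
  return {
    display: getComputedStyle(el).display,
    width: rect.width,
    height: rect.height,
    covered: top !== null && !el.contains(top),
  };
}

// Returns the first layout problem found, or null if none applies.
function diagnoseContainer(info: ContainerInfo): string | null {
  if (info.display === "none") return "container is display: none";
  if (info.width === 0 || info.height === 0) return "container has zero size";
  if (info.covered) return "container is covered by another element";
  return null;
}
```

The overlay test samples only the center point, so a fixed header that covers just the edges would not be reported.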

### UI Customization Confusion (Web)

If the question is about hiding the passcode or invite URL, or removing built-in controls:

- Confirm whether the app uses **Client View or Component View**
- Prefer supported customization options (e.g., `customize.meetingInfo` in Component View)
- Avoid brittle CSS hacks unless there's no supported alternative
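
As a sketch of the supported route, assume `customize.meetingInfo` takes the list of fields to show. The field names here are assumptions to check against the Component View reference for your SDK version, and `buildCustomize` is a hypothetical helper.

```typescript
// Assumption: field names accepted by `customize.meetingInfo`; verify for your version.
const MEETING_INFO_FIELDS: string[] = [
  "topic", "host", "mn", "pwd", "telPwd", "invite", "participant", "dc", "enctype",
];

// Hypothetical helper: keeps every field except the ones listed in `hidden`.
function buildCustomize(hidden: string[]): { meetingInfo: string[] } {
  return {
    meetingInfo: MEETING_INFO_FIELDS.filter((field) => !hidden.includes(field)),
  };
}

// Leave out the passcodes and the invite URL.
const customize = buildCustomize(["pwd", "telPwd", "invite"]);
```

The resulting object would be passed as `customize` when initializing Component View. Hiding fields only changes the UI; it is not an access control.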

See:
- `web/references/component-view-ui-customization.md`

### Client View CSS Fixes

**Toolbar falling off screen:**
```css
#zmmtg-root {
  position: fixed !important;
  top: 0 !important;
  left: 0 !important;
  right: 0 !important;
  bottom: 0 !important;
  width: 100vw !important;
  height: 100vh !important;
  /* Shrink the UI slightly, anchored at the top, so the bottom toolbar fits. */
  transform: scale(0.95) !important;
  transform-origin: top center !important;
}
```

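**Hide your app when the meeting starts** (your code must add the `meeting-active` class to `body`; replace `.your-app` with your app's root selector):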
```css
body.meeting-active .your-app { display: none !important; }
body.meeting-active { background: #000 !important; }
```
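
These rules take effect only while `body` has the `meeting-active` class. A minimal sketch of toggling it, where `setMeetingActive` and `ClassTarget` are hypothetical names:

```typescript
// Hypothetical type: anything with a DOM-style classList.toggle.
interface ClassTarget {
  classList: { toggle(token: string, force?: boolean): boolean };
}

// Hypothetical helper: adds the class when active is true, removes it otherwise.
function setMeetingActive(
  active: boolean,
  target: ClassTarget = document.body,
): void {
  target.classList.toggle("meeting-active", active);
}
```

Call `setMeetingActive(true)` in the `ZoomMtg.init` success callback and `setMeetingActive(false)` when the user leaves or the join fails. Keep `#zmmtg-root` outside `.your-app`, or it will be hidden along with your app.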

## Collecting Logs

See [SDK Logs & Troubleshooting](../../general/references/sdk-logs-troubleshooting.md) for log collection.

## Getting Support

1. Collect SDK logs
2. Note SDK version and platform
3. Document steps to reproduce
4. Contact [Developer Support](https://devsupport.zoom.us/)

## Resources

- **Developer forum**: https://devforum.zoom.us/
- **Support**: https://devsupport.zoom.us/
