# Meeting SDK (Unreal) Pointers

Stable pointer for Unreal Meeting SDK wrapper questions.

Start here:
- [../unreal/SKILL.md](../unreal/SKILL.md)

Common question patterns:
- Which methods are available in the C++ wrapper vs. the Blueprint wrapper?
- Why does wrapper behavior differ from the native platform SDK docs?
- How do I validate that a wrapper version is compatible with my Unreal Engine version?

Practical guidance:
- Start with the wrapper docs and treat them as the source of truth for wrapper behavior.
- Then cross-check base semantics against the native Meeting SDK reference, but only where the wrapper notes indicate parity.
- Use [../unreal/references/versioning-and-compatibility.md](../unreal/references/versioning-and-compatibility.md) for known contradictions and version-lag risks.
