# Meeting SDK - Webinars

Embed webinar experiences using the Meeting SDK.

## Overview

The Meeting SDK can join webinars as well as meetings. This guide covers what changes in a webinar: joining, roles, Q&A, raise hand, polling, practice sessions, and chat.

## Webinar vs Meeting

| Feature | Meeting | Webinar |
|---------|---------|---------|
| Max participants | 100-1000 | 500-50,000 |
| Participant roles | Host, co-host, participant | Host, panelist, attendee |
| Attendee video | Yes | No (view-only) |
| Attendee audio | Yes | Raise hand to unmute |
| Q&A | No | Yes |
| Registration | Optional | Common |
| Practice session | No | Yes |

## Joining Webinars

### Web SDK

```javascript
import ZoomMtgEmbedded from '@zoom/meetingsdk/embedded';

const client = ZoomMtgEmbedded.createClient();

await client.init({
  zoomAppRoot: document.getElementById('meetingSDKElement'),
  language: 'en-US',
});

// Join the webinar (same call as joining a meeting)
await client.join({
  sdkKey: SDK_KEY,
  signature: signature,
  meetingNumber: webinarId,  // Webinar ID
  userName: 'Attendee Name',
  userEmail: 'attendee@example.com',  // Required for registration
  passWord: password,
  tk: registrantToken,  // If registration required
});
```

### Registration Token

If the webinar requires registration:

```javascript
// 1. Register via API first
const response = await axios.post(
  `https://api.zoom.us/v2/webinars/${webinarId}/registrants`,
  {
    email: 'attendee@example.com',
    first_name: 'John',
    last_name: 'Doe'
  },
  { headers: { 'Authorization': `Bearer ${accessToken}` }}
);

// 2. Get registrant token
const registrantToken = response.data.registrant_id;

// 3. Use token when joining
await client.join({
  // ... other params
  tk: registrantToken,
});
```
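Because not every webinar requires registration, it can help to add `tk` only when a token exists. The sketch below reads the token from the registrant's `registrant_id`, as in the example above. The helper names and the sample values are for illustration.

```javascript
// Hypothetical helper: returns the registrant token, or null if there is none.
function extractRegistrantToken(registrant) {
  if (!registrant) return null;
  return registrant.registrant_id;
}

// Hypothetical helper: copies the join options, adding `tk` only when a token exists.
function withRegistrantToken(joinOptions, registrant) {
  const tk = extractRegistrantToken(registrant);
  return tk ? { ...joinOptions, tk } : { ...joinOptions };
}

// Sample values, not real credentials
const joinOptions = withRegistrantToken(
  { meetingNumber: '123456789', userName: 'Attendee Name' },
  { registrant_id: 'EXAMPLE_TOKEN' }
);
console.log(joinOptions.tk);  // EXAMPLE_TOKEN
```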

### Native SDKs (iOS/Android/Windows)

```swift
// iOS - Join webinar
let joinParam = ZoomSDKJoinWebinarParam()
joinParam.webinarNumber = webinarNumber
joinParam.userName = "Attendee"
joinParam.userEmail = "attendee@example.com"
joinParam.webinarPassword = password
joinParam.webinarToken = registrantToken  // If registered

meetingService.joinWebinar(with: joinParam)
```

```kotlin
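import us.zoom.sdk.JoinMeetingOptions
import us.zoom.sdk.JoinMeetingParams

// Android - Join webinar
val joinParams = JoinMeetingParams().apply {
    meetingNo = webinarId
    displayName = "Attendee"
    password = webinarPassword
}

// Webinars use the same join API as meetings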
meetingService.joinMeetingWithParams(context, joinParams, JoinMeetingOptions())
```

## Attendee vs Panelist

### Role Detection

```javascript
// Web SDK
client.on('user-updated', (payload) => {
  const { userId } = payload;
  const user = client.getUser(userId);
  
  // Check role
  if (user.isHost) {
    console.log('User is host');
  } else if (user.userRole === 'panelist') {
    console.log('User is panelist');
  } else {
    console.log('User is attendee');
  }
});
```

### Attendee Limitations

Attendees in webinars have restricted capabilities:

| Action | Attendee Can Do? |
|--------|------------------|
| View video | Yes |
| Send video | No |
| Listen to audio | Yes |
| Unmute self | No (must be promoted) |
| Send chat | To panelists/everyone (if enabled) |
| Ask Q&A | Yes |
| Raise hand | Yes |
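The table can be encoded as a single lookup so UI code does not repeat these rules. This is a minimal sketch; the function name and the `promoted`, `allowedToTalk`, and `chatEnabled` flags are hypothetical app state, not SDK fields.

```javascript
// Hypothetical helper: all three flags are app-tracked state, not SDK properties.
function getAttendeeCapabilities({
  promoted = false,       // Host promoted this user to panelist
  allowedToTalk = false,  // Host allowed this attendee to talk
  chatEnabled = false,    // Host enabled attendee chat
} = {}) {
  return {
    viewVideo: true,
    sendVideo: promoted,
    listenToAudio: true,
    unmuteSelf: promoted || allowedToTalk,
    sendChat: chatEnabled,
    askQuestion: true,
    raiseHand: true,
  };
}

// Being allowed to talk unlocks audio but not video
const caps = getAttendeeCapabilities({ allowedToTalk: true });
console.log(caps.unmuteSelf, caps.sendVideo);  // true false
```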

## Q&A Feature

### Web SDK Q&A

```javascript
// Check if Q&A is enabled
const qaClient = client.getQAClient();
const isQAEnabled = qaClient.isQAEnabled();

// Ask a question
await qaClient.askQuestion('What is the pricing?', false);  // false = public

// Answer a question (panelist/host only)
await qaClient.answerQuestion(questionId, 'The pricing is...');

// Get all questions
const questions = qaClient.getAllQuestions();
questions.forEach(q => {
  console.log(`Q: ${q.text}`);
  console.log(`A: ${q.answerText || 'Unanswered'}`);
});

// Q&A events
client.on('question-created', (payload) => {
  console.log('New question:', payload.question.text);
});

client.on('answer-created', (payload) => {
  console.log('Answer:', payload.answer.text);
});
```

### Native SDK Q&A

```swift
// iOS
let qaController = meetingService.getWebinarQAController()

// Ask question
qaController?.askQuestion("What is the pricing?", isAnonymous: false)

// Get questions (host/panelist)
let questions = qaController?.getAllQuestionList()
```

## Raise Hand

### Web SDK

```javascript
// Raise hand
client.raiseHand();

// Lower hand
client.lowerHand();

// Check status
const myself = client.getCurrentUser();
console.log('Hand raised:', myself.bRaiseHand);

// Event
client.on('user-updated', (payload) => {
  if (payload.bRaiseHand !== undefined) {
    console.log(`${payload.userId} ${payload.bRaiseHand ? 'raised' : 'lowered'} hand`);
  }
});
```
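Hosts typically want to call on attendees in the order hands went up. A minimal sketch, using the `userId` and `bRaiseHand` fields shown above; `createHandQueue` is hypothetical.

```javascript
// Hypothetical helper: a Set keeps insertion order, so the first raised hand is first.
function createHandQueue() {
  const raised = new Set();
  return {
    update({ userId, bRaiseHand }) {
      if (bRaiseHand === undefined) return;  // Update was not about hands
      if (bRaiseHand) raised.add(userId);
      else raised.delete(userId);
    },
    list: () => [...raised],
  };
}

// In the app: client.on('user-updated', (payload) => hands.update(payload));
const hands = createHandQueue();
hands.update({ userId: 7, bRaiseHand: true });
hands.update({ userId: 3, bRaiseHand: true });
hands.update({ userId: 7, bRaiseHand: false });
console.log(hands.list());  // [ 3 ]
```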

### Native SDK

```swift
// iOS
let webinarController = meetingService.getWebinarController()
webinarController?.raiseHand()
webinarController?.lowerHand()
```

## Promote/Demote Attendees

Hosts can promote attendees to panelists, demote them again, or let an attendee talk without changing their role:

```javascript
// Web SDK (host only)
const webinarClient = client.getWebinarClient();

// Promote to panelist (allows video/audio)
await webinarClient.promoteAttendee(userId);

// Demote back to attendee
await webinarClient.demoteAttendee(userId);

// Allow attendee to talk (temporary unmute)
await webinarClient.allowAttendeeTalk(userId);
await webinarClient.disallowAttendeeTalk(userId);
```
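Allowing an attendee to talk is meant to be temporary, so it is worth pairing the two calls so the permission is always revoked. A minimal sketch, assuming the `allowAttendeeTalk` and `disallowAttendeeTalk` calls above return promises; `withTemporaryTalk`, `turn`, and `wait` are hypothetical names.

```javascript
// Hypothetical helper: grants talk permission for the duration of `turn`.
async function withTemporaryTalk(webinarClient, userId, turn) {
  await webinarClient.allowAttendeeTalk(userId);
  try {
    return await turn();
  } finally {
    // Runs whether `turn` resolves or throws
    await webinarClient.disallowAttendeeTalk(userId);
  }
}

// Hypothetical helper: resolves after `ms` milliseconds
const wait = (ms) => new Promise((resolve) => setTimeout(resolve, ms));

// Usage: give the attendee one minute to speak
// await withTemporaryTalk(webinarClient, userId, () => wait(60_000));
```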

## Polling

### Web SDK Polling

```javascript
// Get polling client
const pollingClient = client.getPollingClient();

// Check if polling available
const isAvailable = pollingClient.isPollingEnabled();

// Submit poll answer (attendee)
await pollingClient.submitPollAnswer(pollId, [
  { questionId: 'q1', answerIds: ['a1'] }
]);

// Poll events
client.on('poll-started', (payload) => {
  console.log('Poll started:', payload.poll);
  displayPoll(payload.poll);  // App-defined function that renders the poll
});

client.on('poll-ended', (payload) => {
  console.log('Poll ended');
});
```
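A custom poll form has to turn the attendee's selections into the `{ questionId, answerIds }` array used above. A minimal sketch, assuming the form stores a single answer ID or an array of IDs per question; `toPollAnswers` and the sample IDs are hypothetical.

```javascript
// Hypothetical helper: converts { questionId: answerId | answerId[] } to the submit format.
function toPollAnswers(selections) {
  return Object.entries(selections)
    // concat wraps a single ID in an array and copies an existing array
    .map(([questionId, choice]) => ({ questionId, answerIds: [].concat(choice) }))
    // Assumption: unanswered questions are left out of the submission
    .filter((answer) => answer.answerIds.length > 0);
}

const answers = toPollAnswers({ q1: 'a1', q2: ['a2', 'a3'], q3: [] });
console.log(JSON.stringify(answers));
// [{"questionId":"q1","answerIds":["a1"]},{"questionId":"q2","answerIds":["a2","a3"]}]
```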

## Practice Session

Before a webinar starts, hosts can run a practice session with panelists. Attendees cannot join until the webinar goes live:

```javascript
// Detect practice session
client.on('meeting-status-changed', (payload) => {
  if (payload.status === 'practice') {
    console.log('In practice session - attendees cannot join yet');
  } else if (payload.status === 'webinar') {
    console.log('Webinar is live');
  }
});
```
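The status can drive whether your app shows the webinar or a waiting screen. A minimal sketch, assuming the `practice` and `webinar` status values above; `canEnter` is a hypothetical helper, and treating any other status as "keep waiting" is a design choice.

```javascript
// Hypothetical helper: decides whether to show the webinar or a waiting screen.
function canEnter(role, status) {
  if (status === 'webinar') return true;  // Live: every role can enter
  if (status === 'practice') return role === 'host' || role === 'panelist';
  return false;  // Assumption: unknown status means keep waiting
}

console.log(canEnter('attendee', 'practice'));  // false
console.log(canEnter('panelist', 'practice'));  // true
```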

## Chat in Webinars

In webinars, the chat privilege determines who attendees can message, so check it before sending:

```javascript
// Get chat privilege
const chatClient = client.getChatClient();
const privilege = chatClient.getPrivilege();

// privilege values:
// 1 = No one
// 2 = Host and panelists only  
// 3 = Everyone publicly
// 4 = Everyone publicly and privately

// Send to panelists (attendee)
await chatClient.send('Question about pricing', /* to all panelists */);

// Send to everyone (if allowed)
await chatClient.sendToAll('Hello everyone!');
```
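The privilege values above can be mapped to the recipients an attendee's chat UI should offer. A minimal sketch; the target labels and `getChatTargets` are hypothetical.

```javascript
// Hypothetical labels, keyed by the privilege values listed above.
const CHAT_TARGETS = {
  1: [],
  2: ['panelists'],
  3: ['everyone'],
  4: ['everyone', 'private'],
};

// Unknown values fall back to no recipients, which disables sending.
function getChatTargets(privilege) {
  return CHAT_TARGETS[privilege] ?? [];
}

console.log(getChatTargets(2).includes('everyone'));  // false
console.log(getChatTargets(3).includes('everyone'));  // true
```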

## Webinar-Specific Events

```javascript
// Web SDK events
client.on('webinar-invite', (payload) => {
  // Attendee invited to become panelist
});

client.on('webinar-depromote', (payload) => {
  // Demoted from panelist to attendee
});

client.on('webinar-allow-attendee-chat', (payload) => {
  // Chat permissions changed
});

client.on('webinar-attendee-status', (payload) => {
  // Attendee count updated
  console.log('Attendees:', payload.attendeeCount);
});
```
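Rather than updating the UI inside each handler, you can merge these events into one state object and re-render when it changes. A minimal sketch using three of the events above; `trackWebinarState`, the state fields, and the `onChange` callback are hypothetical.

```javascript
// Hypothetical helper: merges webinar events into one state object.
function trackWebinarState(client, initialRole, onChange) {
  let state = { role: initialRole, invitePending: false, attendeeCount: 0 };

  // Replaces the state and notifies the caller
  const update = (changes) => {
    state = { ...state, ...changes };
    onChange(state);
  };

  client.on('webinar-invite', () => update({ invitePending: true }));
  client.on('webinar-depromote', () => update({ role: 'attendee', invitePending: false }));
  client.on('webinar-attendee-status', ({ attendeeCount }) => update({ attendeeCount }));

  return () => state;  // Getter for the latest state
}
```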

## Best Practices

### For Large Webinars

1. **Keep attendees view-only** - This is the webinar default; promote only those who need to send video
2. **Use Q&A instead of chat** - Answers stay attached to their questions, which is easier to follow with large audiences
3. **Pre-register attendees** - You know who is joining and can control access
4. **Test with a practice session** - Verify your setup before going live

### UI Considerations

```javascript
// Adjust UI based on role
// hideElement, showElement, disableElement, and showAllControls are app-defined helpers
function setupUI(role) {
  if (role === 'attendee') {
    // Hide video controls (attendees can't send video)
    hideElement('#videoControls');

    // Show Q&A and raise hand
    showElement('#qaPanel');
    showElement('#raiseHandButton');

    // Disable unmute (until allowed to talk or promoted)
    disableElement('#unmuteButton');
  } else if (role === 'panelist' || role === 'host') {
    // Full controls
    showAllControls();
  }
}
```
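`setupUI` relies on four DOM helpers that your app must supply. One possible version is sketched below, assuming the element IDs used above; `setElement` is a hypothetical utility, and toggling the `hidden` and `disabled` properties is just one way to do it.

```javascript
// Hypothetical utility: applies property changes if the element exists.
function setElement(selector, changes) {
  const element = document.querySelector(selector);
  if (element) Object.assign(element, changes);
}

function hideElement(selector) {
  setElement(selector, { hidden: true });
}

function showElement(selector) {
  setElement(selector, { hidden: false });
}

function disableElement(selector) {
  setElement(selector, { disabled: true });
}

// Undoes the attendee restrictions, for example after a promotion.
// Assumption: these four IDs are the only role-dependent controls.
function showAllControls() {
  ['#videoControls', '#qaPanel', '#raiseHandButton'].forEach((s) => showElement(s));
  setElement('#unmuteButton', { disabled: false });
}
```

Roles can change during a webinar, so call `setupUI` again after a promotion or demotion, not only on join.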

## Resources

- **Webinar API**: https://developers.zoom.us/docs/api/rest/reference/zoom-api/methods/#tag/Webinars
- **Meeting SDK Webinar**: https://developers.zoom.us/docs/meeting-sdk/web/webinar/
- **Developer Forum**: https://devforum.zoom.us/
