# Meeting SDK Unreal 5-Minute Preflight Runbook

Run these checks before deep debugging.

## Skill Doc Standard Note

- Skill entrypoint is `SKILL.md`.
- This runbook is an operational convention (recommended), not a required skill file.
- SDK/API names can change between versions; validate current names against the official docs or `raw-docs/` before release.

## 1) Confirm Integration Surface

- Confirm this is a Meeting SDK embed in Unreal, not a REST-only flow that just opens a `join_url`.
- Start with the default (full) UI; move to custom UI only after join/start is stable.
- Wrapper platforms (Web/React Native/Electron) require extra runtime and bridge checks.

## 2) Confirm Required Credentials

- Meeting SDK app credentials (Client ID/Secret).
- Meeting SDK signature (JWT), generated on the backend so the Client Secret never ships in the client.
- Meeting number (`meetingNumber`) and password, plus a ZAK (Zoom Access Key) token when a host start flow needs it.
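
A minimal sketch of the backend signature step, assuming an HS256 JWT. The function name `make_sdk_jwt`, the claim names (`appKey`, `iat`, `exp`, `tokenExp`), the 2-hour lifetime, and the 30-second backdate are assumptions; validate the required claims and allowed lifetimes against the current docs.

```python
import base64
import hashlib
import hmac
import json
import time


def _b64url(raw: bytes) -> str:
    # JWT segments use URL-safe base64 with the padding removed.
    return base64.urlsafe_b64encode(raw).rstrip(b"=").decode("ascii")


def make_sdk_jwt(client_id, client_secret, ttl_seconds=7200, now=None):
    """Hypothetical backend helper; never run this inside the Unreal client."""
    # Backdate iat slightly to tolerate small clock differences (assumed 30 s).
    iat = int(time.time() if now is None else now) - 30
    exp = iat + ttl_seconds
    header = {"alg": "HS256", "typ": "JWT"}
    # Assumption: claim names below; confirm them for your SDK version.
    payload = {"appKey": client_id, "iat": iat, "exp": exp, "tokenExp": exp}
    signing_input = ".".join(
        _b64url(json.dumps(part, separators=(",", ":")).encode("utf-8"))
        for part in (header, payload)
    )
    signature = hmac.new(
        client_secret.encode("utf-8"), signing_input.encode("ascii"), hashlib.sha256
    ).digest()
    return f"{signing_input}.{_b64url(signature)}"
```

The client fetches only the resulting token from the backend and passes it to SDK authentication.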

## 3) Confirm Lifecycle Order

1. Initialize the SDK and register event handlers.
2. Authenticate the SDK session with the backend-generated token.
3. Join or start the meeting/webinar with role-appropriate credentials.
4. Handle in-meeting events and network/media state updates.
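
The order above can be modeled as a small guard that rejects out-of-order steps. This is a sketch of the logic only, written in Python for brevity; `Stage` and `LifecycleGuard` are hypothetical names, not SDK types.

```python
from enum import IntEnum


class Stage(IntEnum):
    # Hypothetical stages mirroring the lifecycle order.
    NEW = 0
    INITIALIZED = 1
    AUTHENTICATED = 2
    IN_MEETING = 3


class LifecycleGuard:
    """Hypothetical helper that allows only the next stage in sequence."""

    def __init__(self):
        self.stage = Stage.NEW

    def advance(self, target):
        # Rejects both skipped steps (join before auth) and repeated steps.
        if target != self.stage + 1:
            raise RuntimeError(f"cannot enter {target.name} from {self.stage.name}")
        self.stage = target
```

If a step completes asynchronously, call `advance` from its success callback rather than right after issuing the request, so a pending auth is not mistaken for a finished one.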

## 4) Confirm Event/State Handling

- Correlate meeting/session state changes with participant identity and role.
- Handle reconnect and waiting-room transitions explicitly.
- Keep callback/promise/event handlers idempotent so a repeated event does not trigger a duplicate action.
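
A minimal sketch of an idempotent state handler with explicit reconnect and waiting-room branches. The class, state strings, and action names are hypothetical; map them to the status values your SDK version actually emits.

```python
class MeetingStateTracker:
    """Hypothetical handler; state and action names are assumptions."""

    def __init__(self):
        self.state = "idle"
        self.joined_once = False

    def on_state_changed(self, new_state):
        """Return the action to run, or None when nothing should happen."""
        if new_state == self.state:
            return None  # Duplicate event: no state change, no action.
        self.state = new_state
        if new_state == "waiting_room":
            return "show_waiting_room"
        if new_state == "reconnecting":
            return "show_reconnecting"
        if new_state == "in_meeting":
            if self.joined_once:
                return "resume_session"  # Re-entry skips one-time setup.
            self.joined_once = True
            return "run_first_join_setup"
        return None
```

Tracking `joined_once` separately keeps one-time setup from running again after a reconnect or a return from the waiting room.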

## 5) Confirm Cleanup + Upgrade Posture

- Leave the meeting before releasing SDK resources.
- Remove listeners/subscriptions during component/app teardown.
- Re-check the quarterly SDK version enforcement windows before shipping an update.
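
One way to keep teardown ordered is to register each cleanup step as its setup step succeeds, then unwind in reverse. This sketch uses `contextlib.ExitStack`; the `sdk` object and its method names are hypothetical stand-ins, not the real SDK API.

```python
from contextlib import ExitStack


def open_session(sdk):
    """Set up a session and return a stack whose close() tears it down."""
    # Assumption: sdk exposes these hypothetical setup/cleanup methods.
    with ExitStack() as stack:
        sdk.init()
        stack.callback(sdk.release)
        sdk.add_listeners()
        stack.callback(sdk.remove_listeners)
        sdk.join()
        stack.callback(sdk.leave)
        # Setup succeeded: hand the cleanup steps to the caller.
        # If any step above raises, only the completed steps are undone.
        return stack.pop_all()
```

Calling `close()` on the returned stack runs `leave`, `remove_listeners`, then `release`; a second `close()` does nothing, so repeated teardown is safe.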

## 6) Quick Probes

- Init and auth both succeed before any join/start attempt.
- Join/start completes exactly once on the target platform, with no stale state from a previous session.
- Core media controls (audio/video/share) respond to the expected events.
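
Each probe depends on the previous one, so it helps to stop at the first failure. A minimal sketch, assuming each probe is wrapped as a callable that returns true on success; `first_failed_probe` and the probe names are hypothetical.

```python
def first_failed_probe(probes):
    """Run (name, check) pairs in order; return the first failing name or None."""
    for name, check in probes:
        try:
            passed = check()
        except Exception:
            passed = False  # Treat a crashing probe as a failed probe.
        if not passed:
            return name  # Later probes are skipped; they would only add noise.
    return None


# Hypothetical probes; replace the lambdas with real checks.
probes = [
    ("init_auth", lambda: True),
    ("join_start", lambda: False),
    ("media_controls", lambda: True),
]
print(first_failed_probe(probes))  # prints "join_start"
```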

## 7) Fast Decision Tree

- 401/signature errors -> check backend signature claims, clock skew, and mismatched app credentials.
- UI loads but cannot join -> check for a wrong role, ZAK, or password field, or invalid meeting data.
- Duplicate, missing, or erratic events -> check for listeners attached multiple times or detached too early.
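
For the 401/signature branch, the token can be inspected on the backend to separate claim, clock, and credential problems. A minimal sketch, assuming an HS256 JWT; `diagnose_token`, the claim names (`appKey`, `iat`, `exp`), and the 60-second skew tolerance are assumptions to check against the current docs.

```python
import base64
import hashlib
import hmac
import json


def _b64url_decode(segment):
    # Restore the padding that JWT segments omit.
    return base64.urlsafe_b64decode(segment + "=" * (-len(segment) % 4))


def diagnose_token(token, client_id, client_secret, now, max_skew=60):
    """Hypothetical helper; returns a list of likely causes (empty if none found)."""
    header_b64, payload_b64, sig_b64 = token.split(".")
    claims = json.loads(_b64url_decode(payload_b64))
    problems = []

    # Recompute the HS256 signature with the secret this app should be using.
    expected = hmac.new(
        client_secret.encode("utf-8"),
        f"{header_b64}.{payload_b64}".encode("ascii"),
        hashlib.sha256,
    ).digest()
    if not hmac.compare_digest(expected, _b64url_decode(sig_b64)):
        problems.append("signature does not match Client Secret")

    # Assumption: these claim names are required.
    missing = [c for c in ("appKey", "iat", "exp") if c not in claims]
    if missing:
        return problems + [f"missing claim: {c}" for c in missing]

    if claims["appKey"] != client_id:
        problems.append("appKey does not match Client ID")
    if claims["iat"] > now + max_skew:
        problems.append("iat is in the future (clock skew)")
    if claims["exp"] <= now:
        problems.append("token expired")
    return problems
```

Pass `now` from a trusted clock; using the signing host's own clock would hide the skew being tested.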

## 8) Source Checkpoints

### Official docs

- https://developers.zoom.us/docs/meeting-sdk/unreal/
- https://marketplacefront.zoom.us/sdk/meeting/unreal/MSDKUnrealSDKreferencedocs.html

### Raw docs in repo

- `raw-docs/developers.zoom.us/docs/meeting-sdk/unreal/`
- `raw-docs/marketplacefront.zoom.us/sdk/meeting-sdk/unreal/`
