---
name: zoom-meeting-sdk-unreal
description: |
  Zoom Meeting SDK wrapper integrations for Unreal Engine. Use when building Unreal projects that
  embed Zoom meetings through C++ and Blueprint wrappers, including how wrapper calls map to the SDK.
user-invocable: false
triggers:
  - "meeting sdk unreal"
  - "zoom unreal sdk"
  - "unreal zoom wrapper"
  - "blueprint zoom sdk"
  - "unreal meeting integration"
---

# Zoom Meeting SDK (Unreal Engine)

Use this skill when integrating the Zoom Meeting SDK into Unreal Engine projects.

## Start Here

1. [unreal.md](unreal.md)
2. [concepts/lifecycle-workflow.md](concepts/lifecycle-workflow.md)
3. [concepts/architecture.md](concepts/architecture.md)
4. [examples/join-start-pattern.md](examples/join-start-pattern.md)
5. [scenarios/high-level-scenarios.md](scenarios/high-level-scenarios.md)
6. [references/unreal-reference-map.md](references/unreal-reference-map.md)
7. [references/environment-variables.md](references/environment-variables.md)
8. [references/versioning-and-compatibility.md](references/versioning-and-compatibility.md)
9. [troubleshooting/common-issues.md](troubleshooting/common-issues.md)

## Key Sources

- Docs: https://developers.zoom.us/docs/meeting-sdk/unreal/
- API reference: https://marketplacefront.zoom.us/sdk/meeting/unreal/MSDKUnrealSDKreferencedocs.html
- Broader guide: [../SKILL.md](../SKILL.md)

## Operations

- [RUNBOOK.md](RUNBOOK.md) - 5-minute preflight and debugging checklist.
