# Unreal Architecture

## Layer Model

- Unreal game/app layer (C++ code and Blueprint graphs).
- Unreal wrapper layer (adapts SDK methods for Blueprint and C++ callers).
- Core Meeting SDK layer (defines the baseline native behavior).
- Backend signature/token service (issues the credentials the client uses to authenticate).
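
The layers above can be sketched as plain C++ interfaces to show which layer depends on which. This is a minimal sketch: every type and method name (`ITokenService`, `IMeetingCore`, `MeetingWrapper`, `OnJoinPressed`, the fakes) is hypothetical rather than a Zoom or Unreal API, and the calls are assumed to be synchronous for brevity.

```cpp
#include <cassert>
#include <string>
#include <utility>

// All names are hypothetical stand-ins, not Zoom or Unreal APIs.
// Assumption: calls are synchronous; real auth and join may complete via callbacks.

// Backend layer: hands out a token so no signing secret ships in the client.
class ITokenService {
public:
    virtual ~ITokenService() = default;
    virtual std::string FetchToken() = 0;
};

// Core layer: the native SDK surface the wrapper forwards to.
class IMeetingCore {
public:
    virtual ~IMeetingCore() = default;
    virtual bool Authenticate(const std::string& token) = 0;
    virtual bool Join(const std::string& meetingNumber) = 0;
};

// Wrapper layer: collapses token fetch, auth, and join into one call.
class MeetingWrapper {
public:
    MeetingWrapper(ITokenService& tokens, IMeetingCore& core)
        : tokens_(tokens), core_(core) {}

    bool JoinMeeting(const std::string& meetingNumber) {
        const std::string token = tokens_.FetchToken();
        if (token.empty() || !core_.Authenticate(token)) {
            return false;
        }
        return core_.Join(meetingNumber);
    }

private:
    ITokenService& tokens_;
    IMeetingCore& core_;
};

// Game/app layer: depends only on the wrapper.
bool OnJoinPressed(MeetingWrapper& wrapper, const std::string& meetingNumber) {
    return !meetingNumber.empty() && wrapper.JoinMeeting(meetingNumber);
}

// Fake backend that returns a fixed token.
class FakeTokenService : public ITokenService {
public:
    explicit FakeTokenService(std::string token) : token_(std::move(token)) {}
    std::string FetchToken() override { return token_; }

private:
    std::string token_;
};

// Fake core that checks the wrapper authenticates before joining.
class FakeCore : public IMeetingCore {
public:
    bool Authenticate(const std::string&) override {
        authenticated_ = true;
        return true;
    }
    bool Join(const std::string&) override {
        assert(authenticated_ && "authenticate before joining");
        return authenticated_;
    }

private:
    bool authenticated_ = false;
};

// Wires the four layers together and simulates one button press.
bool DemoJoin(const std::string& token, const std::string& meetingNumber) {
    FakeTokenService tokens(token);
    FakeCore core;
    MeetingWrapper wrapper(tokens, core);
    return OnJoinPressed(wrapper, meetingNumber);
}
```

Because gameplay code sees only the wrapper, the backend and core layers can be replaced with fakes when testing UI logic.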

## Reference Flow

```text
Unreal Gameplay/UI -> Unreal Wrapper -> Meeting SDK Core -> Zoom services
       ^                 |                 |                  |
       |                 v                 v                  v
   Player actions    Wrapper events    Native callbacks   Meeting state
```
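
One way to turn native callbacks into wrapper events is a queue that the game thread drains. A minimal sketch; `NativeStatus`, `MeetingEvent`, `EventBridge`, and their values are hypothetical names.

```cpp
#include <cassert>
#include <cstddef>
#include <functional>
#include <mutex>
#include <utility>
#include <vector>

// Hypothetical enums, not the SDK's actual status values.
enum class NativeStatus { Connecting, InMeeting, Ended };
enum class MeetingEvent { Joining, Joined, Left };

class EventBridge {
public:
    using Handler = std::function<void(MeetingEvent)>;

    // Registers the gameplay/UI handler; call from the game thread.
    void Subscribe(Handler handler) {
        assert(handler != nullptr);
        handler_ = std::move(handler);
    }

    // Native callback entry point; it only translates and enqueues.
    void OnNativeStatus(NativeStatus status) {
        std::lock_guard<std::mutex> lock(mutex_);
        pending_.push_back(Translate(status));
    }

    // Call once per tick on the game thread; returns the number of events drained.
    std::size_t Pump() {
        std::vector<MeetingEvent> batch;
        {
            // Swap under the lock so handlers run without holding it.
            std::lock_guard<std::mutex> lock(mutex_);
            batch.swap(pending_);
        }
        for (MeetingEvent event : batch) {
            if (handler_) {
                handler_(event);
            }
        }
        return batch.size();
    }

private:
    static MeetingEvent Translate(NativeStatus status) {
        switch (status) {
            case NativeStatus::Connecting: return MeetingEvent::Joining;
            case NativeStatus::InMeeting:  return MeetingEvent::Joined;
            case NativeStatus::Ended:      return MeetingEvent::Left;
        }
        return MeetingEvent::Left;  // Unreachable for valid enum values.
    }

    std::mutex mutex_;
    std::vector<MeetingEvent> pending_;
    Handler handler_;
};

// Simulates two native callbacks followed by one game-thread tick.
std::vector<MeetingEvent> DemoFlow() {
    std::vector<MeetingEvent> seen;
    EventBridge bridge;
    bridge.Subscribe([&seen](MeetingEvent event) { seen.push_back(event); });
    bridge.OnNativeStatus(NativeStatus::Connecting);
    bridge.OnNativeStatus(NativeStatus::InMeeting);
    bridge.Pump();
    return seen;
}
```

Queuing preserves callback order and keeps UI updates on the thread that calls `Pump`, at the cost of up to one tick of latency.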

## Key Concept

When implementing or debugging a feature, always distinguish between:
- wrapper behavior (specific to the Unreal integration), and
- core SDK behavior (the semantics described in the native SDK reference).
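
One way to keep the two apart in practice is to tag each failure with the layer that produced it and pass native codes through unchanged. A minimal sketch, assuming the wrapper receives the meeting number as text and the core expects an integer; `CoreJoin`, `WrapperJoin`, `CallResult`, and the result codes are hypothetical.

```cpp
#include <cassert>
#include <cstdint>
#include <string>

// Hypothetical types and codes, not the SDK's actual API.
enum class Layer { None, Wrapper, Core };

struct CallResult {
    Layer failedIn;  // Layer::None on success.
    int nativeCode;  // Unmodified core code; 0 if the core succeeded or was never called.
};

// Stand-in for the core SDK. Assumption: 0 is success, nonzero is an error.
int CoreJoin(std::uint64_t meetingNumber) {
    return meetingNumber == 0 ? 1 : 0;
}

// Wrapper behavior: validate and convert text input, then forward to the core.
CallResult WrapperJoin(const std::string& text) {
    // At most 19 digits always fits in 64 bits, so stoull cannot overflow.
    const bool valid = !text.empty() && text.size() <= 19 &&
                       text.find_first_not_of("0123456789") == std::string::npos;
    if (!valid) {
        return {Layer::Wrapper, 0};
    }
    const int code = CoreJoin(std::stoull(text));
    return {code == 0 ? Layer::None : Layer::Core, code};
}

// Builds a log line that names the layer to investigate.
std::string Describe(const CallResult& result) {
    assert(result.failedIn != Layer::Core || result.nativeCode != 0);
    switch (result.failedIn) {
        case Layer::None:    return "ok";
        case Layer::Wrapper: return "wrapper rejected input";
        case Layer::Core:    return "core error " + std::to_string(result.nativeCode);
    }
    return "unknown";
}
```

With this split, a `Layer::Core` failure can be looked up in the native reference, while a `Layer::Wrapper` failure points at the Unreal-side adaptation code.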
