# Unreal Lifecycle Workflow

## Core Sequence

1. Initialize the plugin/wrapper during Unreal project startup.
2. Initialize the SDK, then authenticate (JWT/signature path).
3. Join or start the meeting.
4. Handle in-meeting events through the wrapper event interfaces.
5. Clean up and release session resources.
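The sequence above can be sketched as a small state machine that rejects out-of-order steps. This is a minimal, engine-free sketch: `Stage`, `MeetingLifecycle`, every method name, and the release-step labels are hypothetical and are not part of the Zoom wrapper or Unreal API. Splitting step 2 into separate init and auth stages and releasing resources in reverse order are also assumptions.

```cpp
#include <cassert>
#include <string>
#include <vector>

// Hypothetical stages; step 2 is split into init and auth (assumption).
enum class Stage { Idle, PluginReady, SdkReady, Authenticated, InMeeting };

// Hypothetical ordering guard; it makes no real SDK calls.
class MeetingLifecycle {
public:
    // Step 1: plugin/wrapper startup.
    bool OnPluginStartup() {
        return Advance(Stage::Idle, Stage::PluginReady, "unload plugin");
    }
    // Step 2a: SDK initialization.
    bool OnSdkInit() {
        return Advance(Stage::PluginReady, Stage::SdkReady, "clean up SDK");
    }
    // Step 2b: a failed auth result leaves the stage unchanged so it can be retried.
    bool OnAuthResult(bool succeeded) {
        return succeeded &&
               Advance(Stage::SdkReady, Stage::Authenticated, "discard auth token");
    }
    // Step 3: join or start succeeded.
    bool OnMeetingEntered() {
        return Advance(Stage::Authenticated, Stage::InMeeting, "leave meeting");
    }
    // Step 4: in-meeting events are accepted only while in a meeting.
    bool AcceptsMeetingEvents() const { return stage_ == Stage::InMeeting; }

    // Step 5: returns the pending release steps, newest first (assumed order),
    // and resets to Idle. A second call returns an empty list.
    std::vector<std::string> Cleanup() {
        std::vector<std::string> steps(pending_.rbegin(), pending_.rend());
        pending_.clear();
        stage_ = Stage::Idle;
        return steps;
    }

    Stage Current() const { return stage_; }

private:
    // Moves to `to` only when currently at `from`, recording how to undo the step.
    bool Advance(Stage from, Stage to, const char* releaseStep) {
        if (stage_ != from) return false;
        stage_ = to;
        pending_.emplace_back(releaseStep);
        return true;
    }

    Stage stage_ = Stage::Idle;
    std::vector<std::string> pending_;
};

// Usage: run every step in order and return the resulting release steps.
inline std::vector<std::string> RunFullLifecycle() {
    MeetingLifecycle lifecycle;
    lifecycle.OnPluginStartup();
    lifecycle.OnSdkInit();
    lifecycle.OnAuthResult(true);
    lifecycle.OnMeetingEntered();
    assert(lifecycle.AcceptsMeetingEvents());
    return lifecycle.Cleanup();
}
```

Because each completed step records its own release step, `Cleanup` also covers partial startups: if authentication fails, only the SDK and plugin steps are released.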

## Wrapper-Specific Risk

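- Method availability differs between the C++ wrapper and the Blueprint wrapper, so a method exposed in one may be missing from the other.
- Some wrapper methods behave differently from their native SDK counterparts, and others are newly introduced by the wrapper.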
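One way to track both risks is a small parity table that records, per method, which wrapper exposes it and how it relates to the native SDK. The sketch below is illustrative only: the types, the `Check` helper, and the `Example*` entries are hypothetical placeholders, and real entries would need to come from the wrapper reference for the version in use.

```cpp
#include <cassert>
#include <map>
#include <string>

// Hypothetical types for a hand-maintained parity table.
enum class Surface { Cpp, Blueprint };
enum class Parity { SameAsNative, Modified, WrapperOnly };
enum class Guidance { Unknown, Unavailable, NativeDocsApply, CheckWrapperDocs };

struct MethodInfo {
    bool inCpp;        // exposed by the C++ wrapper
    bool inBlueprint;  // exposed by the Blueprint wrapper
    Parity parity;     // relationship to the native SDK method
};

using ParityTable = std::map<std::string, MethodInfo>;

// Reports whether a method is usable from a surface and which docs to trust.
inline Guidance Check(const ParityTable& table, const std::string& method,
                      Surface surface) {
    const auto it = table.find(method);
    if (it == table.end()) return Guidance::Unknown;  // not yet verified

    const MethodInfo& info = it->second;
    const bool exposed = (surface == Surface::Cpp) ? info.inCpp : info.inBlueprint;
    if (!exposed) return Guidance::Unavailable;

    // Modified or wrapper-only methods cannot rely on native SDK documentation.
    return info.parity == Parity::SameAsNative ? Guidance::NativeDocsApply
                                               : Guidance::CheckWrapperDocs;
}

// Placeholder entries (assumptions), not real wrapper methods.
inline ParityTable ExampleTable() {
    ParityTable table = {
        {"ExampleShared", {true, true, Parity::SameAsNative}},
        {"ExampleCppOnly", {true, false, Parity::Modified}},
        {"ExampleBlueprintHelper", {false, true, Parity::WrapperOnly}},
    };
    // Sanity check: every listed method is exposed by at least one wrapper.
    for (const auto& entry : table) {
        assert(entry.second.inCpp || entry.second.inBlueprint);
    }
    return table;
}
```

Returning `Unknown` for unlisted methods keeps "not verified yet" distinct from "confirmed missing", so gaps in the table stay visible.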
