# Unreal Join/Start Pattern

## Join/Start Sequence

1. Initialize the wrapper SDK context.
2. Authenticate with a short-lived token/signature issued by your backend.
3. Trigger the join or start call through the wrapper API.
4. Bind wrapper event callbacks before enabling any user-interactive meeting controls.
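
The sequence above can be sketched as a small state machine that rejects out-of-order calls. This is a minimal, engine-free sketch: `WrapperHooks`, `JoinStartFlow`, and their members are hypothetical names, not the Unreal wrapper's API. It also assumes each step reports success synchronously as a `bool`; if your wrapper reports a result through a callback, advance the stage from that callback instead.

```cpp
#include <cassert>
#include <functional>
#include <string>
#include <utility>

// Hypothetical hooks: point each one at the matching call in your wrapper.
// Assumption: every hook returns true on success, synchronously.
struct WrapperHooks {
    std::function<bool()> initialize;
    std::function<bool(const std::string& token)> authenticate;
    std::function<bool(const std::string& meetingNumber, bool asHost)> joinOrStart;
    std::function<bool()> bindCallbacks;
};

// Hypothetical stages, ordered to match steps 1-3.
enum class Stage { Idle, Initialized, Authenticated, JoinRequested };

class JoinStartFlow {
public:
    explicit JoinStartFlow(WrapperHooks hooks) : hooks_(std::move(hooks)) {
        // All four hooks must be set before the flow is used.
        assert(hooks_.initialize && hooks_.authenticate &&
               hooks_.joinOrStart && hooks_.bindCallbacks);
    }

    // Step 1: allowed only once, from Idle.
    bool Initialize() {
        if (stage_ != Stage::Idle || !hooks_.initialize()) return false;
        stage_ = Stage::Initialized;
        return true;
    }

    // Step 2: requires an initialized context and a non-empty backend token.
    bool Authenticate(const std::string& token) {
        if (stage_ != Stage::Initialized || token.empty()) return false;
        if (!hooks_.authenticate(token)) return false;
        stage_ = Stage::Authenticated;
        return true;
    }

    // Step 3: join (asHost == false) or start (asHost == true) after auth.
    bool JoinOrStart(const std::string& meetingNumber, bool asHost) {
        if (stage_ != Stage::Authenticated) return false;
        if (!hooks_.joinOrStart(meetingNumber, asHost)) return false;
        stage_ = Stage::JoinRequested;
        return true;
    }

    // Step 4: allowed any time after initialization; binds at most once.
    bool BindCallbacks() {
        if (stage_ == Stage::Idle) return false;
        if (!callbacksBound_) callbacksBound_ = hooks_.bindCallbacks();
        return callbacksBound_;
    }

    // Gate for the UI: true only after join/start and callback binding.
    bool CanEnableControls() const {
        return stage_ == Stage::JoinRequested && callbacksBound_;
    }

private:
    WrapperHooks hooks_;
    Stage stage_ = Stage::Idle;
    bool callbacksBound_ = false;
};
```

`BindCallbacks` is deliberately accepted at any point after initialization, so callbacks can be bound before the join/start call if you need its status events. Meeting controls stay disabled until both join/start and binding have succeeded.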

## Blueprint/C++ Guardrails

- Confirm that the Blueprint node or C++ function exists in the selected wrapper mode.
- For methods the wrapper modifies, check how their inputs and outputs differ from the native SDK docs.
- When Blueprint nodes diverge from the C++ API, keep shared validation logic in a thin C++ adapter.
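
One possible shape for that adapter is sketched here: a per-mode capability table covers the first guardrail, and a single validation function covers the third. `WrapperMode`, `JoinRequest`, `WrapperAdapter`, the operation names (`"Join"`, `"Start"`), and the validation rules are assumptions for illustration; fill the table from the nodes and functions your wrapper version actually exposes.

```cpp
#include <algorithm>
#include <cassert>
#include <cctype>
#include <map>
#include <set>
#include <string>
#include <utility>

// Hypothetical modes and request shape, not the wrapper's own types.
enum class WrapperMode { Cpp, Blueprint };

struct JoinRequest {
    std::string meetingNumber;
    std::string displayName;
    std::string token;
};

class WrapperAdapter {
public:
    // Maps each mode to the operation names available in that mode.
    using CapabilityTable = std::map<WrapperMode, std::set<std::string>>;

    WrapperAdapter(WrapperMode mode, CapabilityTable table)
        : mode_(mode), table_(std::move(table)) {}

    // True if the selected mode lists the operation.
    bool Supports(const std::string& operation) const {
        const auto it = table_.find(mode_);
        return it != table_.end() && it->second.count(operation) > 0;
    }

    // Shared checks for both modes; an empty string means "valid".
    // Assumption: meeting numbers are digits only.
    static std::string Validate(const JoinRequest& request) {
        const std::string& number = request.meetingNumber;
        const bool numeric = !number.empty() &&
            std::all_of(number.begin(), number.end(),
                        [](unsigned char c) { return std::isdigit(c) != 0; });
        if (!numeric) return "meeting number must be numeric";
        if (request.displayName.empty()) return "display name is required";
        if (request.token.empty()) return "token is required";
        return "";
    }

    // Capability check first, then the shared validation.
    std::string Check(const std::string& operation, const JoinRequest& request) const {
        if (!Supports(operation)) return operation + " is unavailable in this mode";
        return Validate(request);
    }

private:
    WrapperMode mode_;
    CapabilityTable table_;
};

// Usage with a made-up table in which Blueprint mode lists only "Join".
void ExampleUsage() {
    WrapperAdapter::CapabilityTable table;
    table[WrapperMode::Cpp].insert("Join");
    table[WrapperMode::Cpp].insert("Start");
    table[WrapperMode::Blueprint].insert("Join");

    const WrapperAdapter adapter(WrapperMode::Blueprint, table);
    const JoinRequest request{"123456789", "Player One", "backend-token"};
    assert(adapter.Check("Join", request).empty());
    assert(!adapter.Check("Start", request).empty());
}
```

Because both entry points call the same `Validate`, a rule changes in one place even when the Blueprint node and the C++ function take different inputs.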
