# Unreal Meeting SDK Environment Variables

| Variable | Required | Purpose | Where to find |
| --- | --- | --- | --- |
| `ZOOM_SDK_KEY` | Yes | SDK signing identity | Zoom Marketplace -> Meeting SDK app -> App Credentials |
| `ZOOM_SDK_SECRET` | Yes | Server-side signing secret | Zoom Marketplace -> Meeting SDK app -> App Credentials |
| `ZOOM_MEETING_NUMBER` | To join or start a meeting | Meeting identifier | Zoom invite / web portal / Meetings API |
| `ZOOM_MEETING_PASSWORD` | If the meeting has a passcode | Meeting passcode | Zoom invite details / Meetings API |
| `ZOOM_ROLE` | Yes | Signature role (`0` attendee, `1` host) | App business logic |
| `ZOOM_ZAK` | To start a meeting as host | Host authorization token (Zoom Access Key) | Zoom REST API token flow |
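
The Required column can be checked before any SDK call is made. This is a minimal sketch for the backend, where `ZOOM_SDK_SECRET` is available. The `check_env` helper and its `action` and `has_passcode` parameters are hypothetical. It assumes the passcode is needed only when the meeting has one and that starting a meeting calls for role `1`.

```python
from typing import List, Mapping

# Variables marked "Yes" in the Required column.
ALWAYS_REQUIRED = ("ZOOM_SDK_KEY", "ZOOM_SDK_SECRET", "ZOOM_ROLE")


def check_env(env: Mapping[str, str], action: str, has_passcode: bool = False) -> List[str]:
    """Hypothetical helper: list config problems for a "join" or "start" action."""
    if action not in ("join", "start"):
        raise ValueError(f"unknown action: {action}")

    # Both actions need a meeting number.
    required = list(ALWAYS_REQUIRED) + ["ZOOM_MEETING_NUMBER"]
    if has_passcode:
        # Assumption: the passcode is only needed when the meeting has one.
        required.append("ZOOM_MEETING_PASSWORD")
    if action == "start":
        required.append("ZOOM_ZAK")

    # Unset and empty values both count as missing.
    problems = [f"missing {name}" for name in required if not env.get(name)]

    role = env.get("ZOOM_ROLE")
    if role and role not in ("0", "1"):
        problems.append("ZOOM_ROLE must be 0 (attendee) or 1 (host)")
    elif action == "start" and role == "0":
        # Assumption: starting a meeting requires the host role.
        problems.append("ZOOM_ROLE must be 1 to start a meeting")
    return problems
```

Passing `os.environ` as `env` checks the live environment. Returning a list reports every problem in one pass instead of failing on the first.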

## Notes

- Keep signing logic and `ZOOM_SDK_SECRET` on a server, outside the Unreal client.
- Treat local config values as development-only, and never commit secrets to source control.
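
To show what server-side signing might look like, here is a minimal sketch, assuming the signature is an HS256 JWT. The `make_signature` helper, the two-hour lifetime, and the claim names (`appKey`, `mn`, `role`, `iat`, `exp`, `tokenExp`) are assumptions; check them against the Meeting SDK authorization docs for your SDK version.

```python
import base64
import hashlib
import hmac
import json
import time
from typing import Mapping, Optional


def _b64url(data: bytes) -> str:
    # JWT segments use URL-safe base64 without padding.
    return base64.urlsafe_b64encode(data).rstrip(b"=").decode("ascii")


def make_signature(env: Mapping[str, str], ttl_seconds: int = 7200,
                   now: Optional[int] = None) -> str:
    """Hypothetical server-side helper: return a signed HS256 JWT."""
    issued_at = int(time.time()) if now is None else now
    expires_at = issued_at + ttl_seconds  # Assumption: two-hour default lifetime.

    header = {"alg": "HS256", "typ": "JWT"}
    # Assumption: these claim names may differ by SDK version.
    payload = {
        "appKey": env["ZOOM_SDK_KEY"],
        "mn": env["ZOOM_MEETING_NUMBER"],
        "role": int(env["ZOOM_ROLE"]),
        "iat": issued_at,
        "exp": expires_at,
        "tokenExp": expires_at,
    }

    # The signing input is "<encoded header>.<encoded payload>".
    signing_input = ".".join(
        _b64url(json.dumps(part, separators=(",", ":")).encode("utf-8"))
        for part in (header, payload)
    )
    # The secret is used only as the HMAC key and is never placed in the token.
    digest = hmac.new(
        env["ZOOM_SDK_SECRET"].encode("utf-8"),
        signing_input.encode("ascii"),
        hashlib.sha256,
    ).digest()
    return f"{signing_input}.{_b64url(digest)}"
```

The Unreal client would request this token from the backend and receive only the signed, expiring string. A secret shipped in a packaged build can be extracted and used to sign arbitrary tokens.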
