# Unreal Reference Map

## Sources

- Docs: https://developers.zoom.us/docs/meeting-sdk/unreal/
- API Reference: https://marketplacefront.zoom.us/sdk/meeting/unreal/MSDKUnrealSDKreferencedocs.html

## Crawl Coverage Snapshot

- Docs pages captured: `6`
- API reference pages captured: `1` (single consolidated mapping page)

## Reference Characteristics

- Lists many wrapper interfaces and controllers.
- States explicitly which methods are available in the C++ wrapper and which in the Blueprint wrapper.
- Notes methods that the wrapper modifies or adds relative to base Meeting SDK behavior.
- Directs developers to the Windows SDK reference for methods whose base semantics are unchanged.
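
The characteristics above suggest a lookup order: check wrapper availability first, then pick the reference to read. A minimal sketch, assuming the mapping page has been transcribed by hand into records; `Status`, `MethodEntry`, `reference_for`, and the `Example*` method names are hypothetical and are not part of the SDK.

```python
from dataclasses import dataclass
from enum import Enum
from typing import Optional


class Status(Enum):
    """Hypothetical labels for how a wrapper method relates to the base SDK."""
    UNCHANGED = "unchanged"
    MODIFIED = "modified"
    NEW = "new"


@dataclass(frozen=True)
class MethodEntry:
    """Hypothetical record for one method on the mapping page."""
    name: str
    in_cpp: bool
    in_blueprint: bool
    status: Status


def reference_for(entry: MethodEntry, caller: str) -> Optional[str]:
    """Return the reference to read, or None if the caller's wrapper lacks the method."""
    if caller not in ("cpp", "blueprint"):
        raise ValueError(f"unknown caller: {caller}")
    available = entry.in_cpp if caller == "cpp" else entry.in_blueprint
    if not available:
        return None
    # Unchanged methods defer to the Windows SDK reference for base semantics.
    if entry.status is Status.UNCHANGED:
        return "Windows SDK reference"
    # Modified or new methods are noted in the Unreal API reference itself.
    return "Unreal API reference"


# Placeholder entries, not real SDK methods.
base_method = MethodEntry("ExampleBase", True, False, Status.UNCHANGED)
new_method = MethodEntry("ExampleNew", True, True, Status.NEW)

print(reference_for(base_method, "cpp"))        # Windows SDK reference
print(reference_for(base_method, "blueprint"))  # None
print(reference_for(new_method, "blueprint"))   # Unreal API reference
```

Checking availability first avoids relying on Windows SDK semantics for a method that the chosen wrapper does not expose.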

## Drift Signals to Watch

- The Unreal wrapper version lagging behind the latest native platform SDK versions.
- Blueprint node names or signatures changing between Unreal wrapper releases.
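
Both signals can be checked mechanically. A minimal sketch, assuming purely numeric dotted version strings and per-release snapshots that map each Blueprint node name to its signature; `wrapper_lags`, `diff_nodes`, the version numbers, and the `Example*` node names are hypothetical placeholders.

```python
from itertools import zip_longest
from typing import Dict, List


def wrapper_lags(wrapper: str, native: str) -> bool:
    """Return True if the wrapper version is older than the native SDK version.

    Assumption: versions are dotted integers with no suffixes such as "-beta".
    """
    left = [int(part) for part in wrapper.split(".")]
    right = [int(part) for part in native.split(".")]
    # Missing components count as 0, so "1.2" equals "1.2.0".
    for w, n in zip_longest(left, right, fillvalue=0):
        if w != n:
            return w < n
    return False


def diff_nodes(old: Dict[str, str], new: Dict[str, str]) -> Dict[str, List[str]]:
    """Compare two snapshots of {node name: signature}."""
    return {
        "removed": sorted(old.keys() - new.keys()),
        "added": sorted(new.keys() - old.keys()),
        # Same name in both releases, different signature text.
        "changed": sorted(k for k in old.keys() & new.keys() if old[k] != new[k]),
    }


# Placeholder snapshots, not real Blueprint nodes or release numbers.
previous = {"ExampleJoin": "(Id)", "ExampleMute": "()"}
current = {"ExampleJoin": "(Id, Name)", "ExampleMuteAudio": "()"}

print(wrapper_lags("1.9.0", "1.10.0"))  # True
print(diff_nodes(previous, current))
```

In this sketch a renamed node appears as one `removed` entry plus one `added` entry, so such pairs need a manual look to confirm the rename.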
