# Unreal Versioning and Compatibility

## Observed Versions

- Local package version: `v6.1.5.43366` (`UE v5.4.3`)
- Local package name: `zoom-meeting-sdk-unreal-engine-6.1.5-full`
- Docs baseline: the Unreal Meeting SDK docs tree that was current when this crawl captured it.
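
The version string and the package name encode overlapping information, so they can be cross-checked before integration. This is a minimal sketch for the package observed here, and the type, field, and function names are hypothetical.

```python
import re
from typing import NamedTuple


class WrapperVersion(NamedTuple):
    major: int
    minor: int
    patch: int
    build: int


def parse_wrapper_version(text: str) -> WrapperVersion:
    """Hypothetical helper: parse a four-part version with an optional 'v' prefix."""
    match = re.fullmatch(r"v?(\d+)\.(\d+)\.(\d+)\.(\d+)", text)
    if match is None:
        raise ValueError(f"unrecognized wrapper version: {text!r}")
    return WrapperVersion(*map(int, match.groups()))


def package_name_matches(name: str, version: WrapperVersion) -> bool:
    """Hypothetical helper: check the package name carries the same first three fields."""
    match = re.fullmatch(r"zoom-meeting-sdk-unreal-engine-(\d+\.\d+\.\d+)-full", name)
    expected = f"{version.major}.{version.minor}.{version.patch}"
    return match is not None and match.group(1) == expected


observed = parse_wrapper_version("v6.1.5.43366")
print(package_name_matches("zoom-meeting-sdk-unreal-engine-6.1.5-full", observed))  # True
```

The package name omits the fourth field (`43366`), so record the full version string rather than the name when identifying a package.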

## Compatibility Practices

- Verify that the project's Unreal Engine version is compatible with the wrapper package before integrating the SDK.
- Confirm that each wrapper API you depend on is available from both C++ and Blueprint.
- Maintain a version matrix (Unreal Engine version x wrapper version x Meeting SDK behavior).
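
These practices can be combined into one preflight check. The sketch below reads the engine version from the `EngineAssociation` field of a `.uproject` file, looks up the (engine, wrapper) pair in a matrix, and reports APIs missing from either path. Keying the matrix on the engine's major.minor series is an assumption. The API names (`ExampleJoinApi`, `ExampleShareApi`) and their availability flags are hypothetical placeholders, not real wrapper APIs or test results, and the helper names are hypothetical too.

```python
import json
import re
from dataclasses import dataclass


@dataclass(frozen=True)
class ApiCheck:
    cpp: bool          # verified as callable from C++
    blueprint: bool    # verified as exposed to Blueprint
    behavior: str = ""  # free-form note on observed Meeting SDK behavior


# Assumption: rows are keyed by (engine major.minor, full wrapper version).
# The API names and flags are hypothetical; replace them with your own results.
MATRIX = {
    ("5.4", "6.1.5.43366"): {
        "ExampleJoinApi": ApiCheck(cpp=True, blueprint=True),
        "ExampleShareApi": ApiCheck(cpp=True, blueprint=False),
    },
}


def engine_series(uproject_text: str) -> str:
    """Return major.minor from EngineAssociation, rejecting non-version values."""
    association = json.loads(uproject_text).get("EngineAssociation", "")
    match = re.fullmatch(r"(\d+\.\d+)(\.\d+)?", association)
    if match is None:
        raise ValueError(f"no engine version in EngineAssociation: {association!r}")
    return match.group(1)


def preflight(uproject_text: str, wrapper: str, required: list[str]) -> list[str]:
    """Return a list of problems; an empty list means every check passed."""
    engine = engine_series(uproject_text)
    row = MATRIX.get((engine, wrapper))
    if row is None:
        return [f"untested pair: UE {engine} with wrapper {wrapper}"]
    problems = []
    for api in required:
        check = row.get(api)
        if check is None:
            problems.append(f"{api}: not verified")
            continue
        if not check.cpp:
            problems.append(f"{api}: missing C++ path")
        if not check.blueprint:
            problems.append(f"{api}: missing Blueprint path")
    return problems


project = '{"EngineAssociation": "5.4"}'
print(preflight(project, "6.1.5.43366", ["ExampleJoinApi", "ExampleShareApi"]))
# ['ExampleShareApi: missing Blueprint path']
```

An unknown pair is reported as a problem rather than passed, so an engine or wrapper upgrade forces a new matrix row. Projects on source-built engines may hold an identifier instead of a version number in `EngineAssociation`; the sketch rejects those rather than guessing.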

## Contradiction/Drift Notes

- The Unreal package's `CHANGELOG.md` currently points to a Windows changelog URL (a packaging inconsistency).
- For methods the wrapper leaves unchanged, the wrapper docs defer to the Windows SDK's base behavior; re-verify that assumption for each wrapper release.
- In this workspace snapshot, the Unreal wrapper package version lags behind the current mobile and desktop package streams.
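
The version-lag note can be re-checked mechanically on each package update. This is a rough sketch. The stream names, stream versions, and helper names are hypothetical placeholders.

```python
def release(version: str) -> tuple[int, ...]:
    """Reduce a version to its first three numeric fields, dropping any further field."""
    return tuple(int(part) for part in version.lstrip("v").split(".")[:3])


def streams_ahead(wrapper: str, streams: dict[str, str]) -> list[str]:
    """Return the names of streams whose release is newer than the wrapper's."""
    return sorted(name for name, ver in streams.items() if release(ver) > release(wrapper))


# Hypothetical inputs: the stream versions are not real.
streams = {"stream-a": "6.10.0", "stream-b": "6.1.5"}

print(streams_ahead("v6.1.5.43366", streams))  # ['stream-a']
```

Versions are compared as integer tuples because string comparison misorders them (`"6.10.0"` sorts before `"6.9.0"`). Behavior inherited from the Windows SDK cannot be checked this way and still needs to be verified per wrapper release.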
