# Unreal High-Level Scenarios

## Scenario 1: Virtual event experience

- The Unreal scene renders a branded environment.
- The Meeting SDK feeds participant media onto surfaces in the scene.
- Hosts control sessions from an Unreal UI panel.
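
One way to feed participant media into scene surfaces is a per-participant "latest frame" mailbox. This is a minimal sketch in standard C++ that hands frames from another thread to the game thread and stores them as 4-byte BGRA. `VideoFrame`, `ParticipantFrameMailbox`, and their members are hypothetical names, not Meeting SDK or Unreal APIs.

```cpp
#include <cassert>
#include <cstddef>
#include <cstdint>
#include <mutex>
#include <unordered_map>
#include <utility>
#include <vector>

// Hypothetical frame type: tightly packed BGRA, 4 bytes per pixel.
struct VideoFrame {
    int Width = 0;
    int Height = 0;
    std::vector<std::uint8_t> Bgra;
};

// Hypothetical hand-off between a media thread and the game thread.
class ParticipantFrameMailbox {
public:
    // Media thread: store the frame, replacing any frame not yet consumed.
    void Publish(std::uint32_t ParticipantId, VideoFrame Frame) {
        assert(Frame.Bgra.size() == static_cast<std::size_t>(Frame.Width) *
                                        static_cast<std::size_t>(Frame.Height) * 4);
        std::lock_guard<std::mutex> Lock(Mutex);
        Pending[ParticipantId] = std::move(Frame);
    }

    // Game thread: move out the newest frame. Returns false if nothing new arrived.
    bool TryTakeLatest(std::uint32_t ParticipantId, VideoFrame& OutFrame) {
        std::lock_guard<std::mutex> Lock(Mutex);
        auto It = Pending.find(ParticipantId);
        if (It == Pending.end()) {
            return false;
        }
        OutFrame = std::move(It->second);
        Pending.erase(It);
        return true;
    }

    // Drop any pending frame, e.g. when a participant leaves.
    void Remove(std::uint32_t ParticipantId) {
        std::lock_guard<std::mutex> Lock(Mutex);
        Pending.erase(ParticipantId);
    }

private:
    std::mutex Mutex;
    std::unordered_map<std::uint32_t, VideoFrame> Pending;
};
```

Keeping only the newest frame bounds pending memory to one frame per participant: if rendering falls behind, stale frames are dropped instead of queued. Each tick, the game thread would call `TryTakeLatest` and update the surface texture only when it returns `true`.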

## Scenario 2: Industrial remote collaboration

- Engineers join a meeting from an Unreal simulation app.
- Shared scene context accompanies the live meeting discussion.
- A Blueprint layer drives low-code UI interactions.
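
A Blueprint layer stays simple when it talks to a small facade rather than to the SDK wrapper directly. This is a minimal sketch of such a facade in standard C++, assuming joining is asynchronous (a request now, a result callback later) and that all methods run on the game thread. `MeetingFacade`, `EMeetingState`, and `JoinBackend` are hypothetical names, not Meeting SDK APIs.

```cpp
#include <cassert>
#include <functional>
#include <string>
#include <utility>

// Hypothetical UI-facing states.
enum class EMeetingState { Idle, Joining, InMeeting, Failed };

// Hypothetical facade. Assumption: every method is called on the game thread.
class MeetingFacade {
public:
    // Stand-in for the real wrapper call; returns true if the request was accepted.
    using JoinBackend = std::function<bool(const std::string&)>;
    using StateListener = std::function<void(EMeetingState)>;

    explicit MeetingFacade(JoinBackend InBackend) : Backend(std::move(InBackend)) {
        assert(Backend != nullptr);
    }

    void SetStateListener(StateListener InListener) { Listener = std::move(InListener); }
    EMeetingState GetState() const { return State; }

    // UI entry point: rejects empty IDs and duplicate join requests.
    bool RequestJoin(const std::string& MeetingId) {
        if (MeetingId.empty() || State == EMeetingState::Joining ||
            State == EMeetingState::InMeeting) {
            return false;
        }
        SetState(EMeetingState::Joining);
        if (!Backend(MeetingId)) {
            SetState(EMeetingState::Failed);
            return false;
        }
        return true;
    }

    // Called when the asynchronous join finishes; ignored unless a join is pending.
    void HandleJoinResult(bool bSucceeded) {
        if (State != EMeetingState::Joining) {
            return;
        }
        SetState(bSucceeded ? EMeetingState::InMeeting : EMeetingState::Failed);
    }

    // Called when the meeting ends; returns the UI to its idle state.
    void HandleMeetingEnded() { SetState(EMeetingState::Idle); }

private:
    void SetState(EMeetingState NewState) {
        State = NewState;
        if (Listener) {
            Listener(State);
        }
    }

    JoinBackend Backend;
    StateListener Listener;
    EMeetingState State = EMeetingState::Idle;
};
```

In an Unreal project, `RequestJoin` would map to a `UFUNCTION(BlueprintCallable)` and the listener to a `BlueprintAssignable` dynamic multicast delegate, so widgets react to state changes without handling SDK types.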

## Scenario 3: Training/education simulation

- Learners join the meeting through the Unreal experience.
- Blueprint presents simplified session controls and overlays.
- A fallback path covers wrapper/API differences across versions.
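
The fallback path can be modeled as an ordered list of strategies for each control, tried from most to least preferred. This is a minimal sketch, assuming each strategy can report at runtime whether the installed wrapper version supports it. `ControlStrategy` and `RunWithFallback` are hypothetical names, not Meeting SDK APIs.

```cpp
#include <cassert>
#include <functional>
#include <string>
#include <vector>

// Hypothetical description of one way to perform a session control.
struct ControlStrategy {
    std::string Name;                   // Non-empty label for logs and diagnostics.
    std::function<bool()> IsAvailable;  // Assumption: a runtime capability check.
    std::function<bool()> Run;          // Returns true on success.
};

// Tries strategies in order and returns the name of the first one that is
// available and succeeds, or an empty string if none does.
std::string RunWithFallback(const std::vector<ControlStrategy>& Strategies) {
    for (const ControlStrategy& Strategy : Strategies) {
        assert(Strategy.IsAvailable != nullptr && Strategy.Run != nullptr);
        if (Strategy.IsAvailable() && Strategy.Run()) {
            return Strategy.Name;
        }
    }
    return {};
}
```

An empty result tells the UI to disable or hide the control. Falling through after a failed `Run` is only safe when a failed attempt leaves no partial side effects. Calls that do not exist at all in an older wrapper also need a compile-time guard, since a runtime check cannot prevent a build error.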
