# Unreal Common Issues

## 1. Wrapper method mismatch

- Check whether the method is available in the C++ wrapper, the Blueprint wrapper, or both.
- Check whether the Blueprint node was renamed or its signature changed, and update call sites to match.
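
One quick way to run the availability check is to scan a wrapper header. This is a minimal sketch, assuming the wrapper exposes Blueprint nodes through Unreal's `UFUNCTION(BlueprintCallable)` or `UFUNCTION(BlueprintPure)` specifiers and that each macro and declaration fits on one line. The class and method names in the sample header are hypothetical, not the Zoom wrapper API.

```python
import re

# Assumption: single-line declarations that end in ";".
METHOD = re.compile(r"\b(\w+)\s*\(.*\)\s*(?:const\s*)?(?:override\s*)?;$")
DISPLAY_NAME = re.compile(r'DisplayName\s*=\s*"([^"]+)"')


def blueprint_exposure(header_text):
    """Map each method to its Blueprint name, or None if it is not exposed here."""
    result = {}
    pending_macro = ""
    for raw in header_text.splitlines():
        line = raw.strip()
        if line.startswith("//"):
            continue
        if line.startswith("UFUNCTION("):
            # Remember the macro; it applies to the next declaration.
            pending_macro = line
            continue
        match = METHOD.search(line)
        if not match:
            continue
        name = match.group(1)
        if "BlueprintCallable" in pending_macro or "BlueprintPure" in pending_macro:
            # DisplayName overrides the node title, a common source of "renamed" nodes.
            display = DISPLAY_NAME.search(pending_macro)
            result[name] = display.group(1) if display else name
        else:
            result[name] = None
        pending_macro = ""
    return result


# Hypothetical header; these names are not from the real wrapper.
SAMPLE_HEADER = """
class UExampleMeeting : public UObject
{
    GENERATED_BODY()
public:
    UFUNCTION(BlueprintCallable, meta=(DisplayName="Join Example Meeting"))
    bool JoinExample(const FString& Id);
    UFUNCTION(BlueprintPure)
    bool IsInExample() const;
    void LeaveExample();
};
"""

print(blueprint_exposure(SAMPLE_HEADER))
```

A `None` result only means the method is not exposed by this header; a separate Blueprint wrapper class may still provide an equivalent node.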

## 2. Join/start behavior not matching expectations

- Compare the wrapper docs with the base SDK semantics for the same join/start call.
- Verify that the token/signature is valid and that its role matches the intended action (join or start).
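
The token check can be partly automated by decoding the payload. This is a minimal sketch, assuming the token is a JWT with the standard `iat` and `exp` claims (Unix seconds) and an optional numeric `role` claim; the `role` name and its values are assumptions to confirm against the SDK auth docs. It reads the claims only and does not verify the cryptographic signature.

```python
import base64
import json
import time


def decode_payload(token):
    """Return the JWT payload as a dict without verifying the signature."""
    payload = token.split(".")[1]
    # JWT segments are base64url with the padding stripped; restore it.
    padded = payload + "=" * (-len(payload) % 4)
    return json.loads(base64.urlsafe_b64decode(padded))


def token_problems(token, expected_role, now=None):
    """List claim-level problems that could explain a failed join or start."""
    now = time.time() if now is None else now
    claims = decode_payload(token)
    problems = []
    if "exp" not in claims:
        problems.append("missing exp")
    elif claims["exp"] <= now:
        problems.append("expired")
    if claims.get("iat", 0) > now:
        problems.append("issued in the future (check clock skew)")
    # Assumption: "role" is optional, so it is compared only when present.
    if "role" in claims and claims["role"] != expected_role:
        problems.append("role mismatch")
    return problems


def fake_token(claims):
    """Hypothetical helper: build an unsigned token for local experiments only."""
    body = base64.urlsafe_b64encode(json.dumps(claims).encode()).decode()
    return "header." + body.rstrip("=") + ".signature"


sample = fake_token({"iat": 1000, "exp": 2000, "role": 0})
print(token_problems(sample, expected_role=1, now=3000))
```

If the claims look correct, verify the signature itself on the backend that holds the signing secret.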

## 3. Version mismatch issues

- Confirm that your Unreal Engine version is compatible with the wrapper package.
- Verify that the wrapper package and the docs you are reading come from the same release family.

## 4. Packaging contradictions

- If the changelog or reference links contradict each other, rely on observed runtime behavior, validated wrapper docs, and a controlled test matrix.
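
A controlled test matrix can be as simple as the full cross product of the variables you suspect. This is a minimal sketch with hypothetical axes and a simulated outcome; replace them with your own versions and recorded pass/fail results.

```python
from itertools import product


def build_matrix(axes):
    """Return every combination of axis values as a list of dicts."""
    names = list(axes)
    return [dict(zip(names, combo)) for combo in product(*axes.values())]


def suspect_values(results):
    """Return (axis, value) pairs that appear only in failing runs."""
    passed, failed = set(), set()
    for config, ok in results:
        (passed if ok else failed).update(config.items())
    return failed - passed


# Hypothetical axes; the labels are placeholders, not real releases.
AXES = {
    "engine": ["engine-A", "engine-B"],
    "wrapper": ["wrapper-X", "wrapper-Y"],
    "entry": ["cpp", "blueprint"],
}

# Simulated outcome for illustration: every run with wrapper-Y fails.
results = [(cfg, cfg["wrapper"] != "wrapper-Y") for cfg in build_matrix(AXES)]
print(suspect_values(results))
```

An empty set despite failures suggests an interaction between axes (for example, one engine and wrapper pairing) rather than a single bad value.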
