# Meeting SDK Unreal Guide

## Scope

Integrating the Meeting SDK wrapper for Unreal Engine, covering both its C++ surface and what it exposes to Blueprint.

## Validation Snapshot

- Docs coverage: the get-started, integrate, PKCE auth, error codes, and reference landing pages.
- API reference: captured as a single consolidated wrapper reference page.
- Local package checked: `zoom-meeting-sdk-unreal-engine-6.1.5-full` (`UE v5.4.3`), including its sample project.
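
The package and engine versions in this snapshot can serve as a baseline for a preflight check. This is a minimal sketch, assuming the wrapper version appears in the package name as `x.y.z` and the project's `.uproject` file stores a `major.minor` value in `EngineAssociation` (source-built engines may store a different identifier). The helpers `wrapper_version` and `check_alignment` are hypothetical and are not part of the SDK.

```python
import json
import re

# Baseline values taken from the validation snapshot.
VALIDATED_PACKAGE = "zoom-meeting-sdk-unreal-engine-6.1.5-full"
VALIDATED_ENGINE = "5.4.3"


def wrapper_version(package_name: str) -> str:
    """Hypothetical helper: extract the x.y.z version from a package name."""
    # Assumption: the version is a dash-delimited x.y.z segment.
    match = re.search(r"-(\d+\.\d+\.\d+)(?:-|$)", package_name)
    if match is None:
        raise ValueError(f"no x.y.z version found in {package_name!r}")
    return match.group(1)


def check_alignment(package_name: str, uproject_text: str) -> list[str]:
    """Hypothetical helper: list differences from the validated baseline."""
    warnings = []

    found = wrapper_version(package_name)
    expected = wrapper_version(VALIDATED_PACKAGE)
    if found != expected:
        warnings.append(f"wrapper {found} differs from validated {expected}")

    # Assumption: EngineAssociation holds major.minor, so drop the patch number.
    engine = json.loads(uproject_text).get("EngineAssociation", "")
    expected_engine = ".".join(VALIDATED_ENGINE.split(".")[:2])
    if engine != expected_engine:
        warnings.append(f"engine {engine!r} differs from validated {expected_engine}")

    return warnings


if __name__ == "__main__":
    # Inline stand-in for the contents of a real .uproject file.
    print(check_alignment(VALIDATED_PACKAGE, '{"EngineAssociation": "5.4"}'))
```

A warning means the combination differs from the one checked here, not that it is unsupported.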

## Practical Guidance

1. Before coding, confirm that your wrapper version and Unreal Engine version are aligned.
2. For each method you need, confirm whether it is available in the C++ wrapper, the Blueprint wrapper, or both.
3. Treat the wrapper docs as a mapping onto the underlying SDK, then cross-check base semantics against the Meeting SDK Windows/native references.
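
Step 2 can be approximated by scanning the wrapper headers. This is a rough sketch that looks for Unreal's standard `UFUNCTION(BlueprintCallable)` or `UFUNCTION(BlueprintPure)` specifiers. It matches by name only, and Blueprint nodes can be renamed or modified, so a `cpp-only` result can miss a Blueprint node that has a different name. The helpers `blueprint_methods` and `availability`, along with the `Example*` methods in the sample header, are hypothetical and are not SDK APIs.

```python
import re

# Matches UFUNCTION(<specifiers>) plus the name of the declaration that follows.
# Allows one level of nested parentheses, e.g. meta = (DisplayName = "...").
UFUNCTION_RE = re.compile(
    r"UFUNCTION\s*\((?P<spec>(?:[^()]|\([^()]*\))*)\)"
    r"\s*[^;{(]*?\b(?P<name>\w+)\s*\("
)


def blueprint_methods(header_text: str) -> set[str]:
    """Hypothetical helper: names marked BlueprintCallable or BlueprintPure."""
    return {
        match.group("name")
        for match in UFUNCTION_RE.finditer(header_text)
        if re.search(r"\bBlueprint(?:Callable|Pure)\b", match.group("spec"))
    }


def availability(method: str, header_text: str) -> str:
    """Hypothetical helper: classify where a method name appears in the headers."""
    if method in blueprint_methods(header_text):
        return "blueprint"
    # Plain text match, so a commented-out declaration also counts.
    if re.search(rf"\b{re.escape(method)}\s*\(", header_text):
        return "cpp-only"
    return "not-found"


# Hypothetical header fragment; these are not real wrapper methods.
SAMPLE_HEADER = """
UFUNCTION(BlueprintCallable, Category = "Example", meta = (DisplayName = "Example Join"))
bool ExampleJoin(const FString& MeetingNumber);

UFUNCTION()
void ExampleReflectedOnly();

void ExampleNativeOnly();
"""

if __name__ == "__main__":
    for name in ("ExampleJoin", "ExampleNativeOnly", "ExampleMissing"):
        print(name, availability(name, SAMPLE_HEADER))
```

This is a text heuristic rather than a C++ parser, so confirm each result against the wrapper reference page. It reports where a name is declared and says nothing about behavior, which is what step 3 covers.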
