# Meeting SDK Web 5-Minute Preflight Runbook

Run these checks before starting any deep debugging.

## Skill Doc Standard Note

- The skill entrypoint is `SKILL.md`.
- This runbook is a recommended operational convention, not a required skill file.
- SDK/API names can drift between versions; validate current names against the official docs or `raw-docs/` before release.

## 1) Confirm Integration Surface

- Confirm the app embeds the meeting with the Meeting SDK for Web, rather than only opening a REST `join_url`.
- Start with the default/full UI, and move to a custom UI only after join/start is stable.
- Wrapper platforms (Web/React Native/Electron) require extra runtime and bridge checks.

## 2) Confirm Required Credentials

- Meeting SDK app credentials (Client ID/Secret).
- Backend-generated Meeting SDK signature/JWT.
- Meeting identifiers (`meetingNumber`, password) and ZAK for host start flows when needed.
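
A minimal sketch of the backend signature step, as an HS256 JWT built with Node's standard library. It uses the claim names `sdkKey`, `mn`, `role`, and `tokenExp` with a two-hour lifetime; `createMeetingSignature` is a hypothetical helper.

```typescript
import { Buffer } from "node:buffer";
import { createHmac } from "node:crypto";

// Hypothetical input shape for this sketch.
interface SignatureInput {
  clientId: string;
  clientSecret: string; // server-side only
  meetingNumber: string;
  role: 0 | 1; // 0 = participant, 1 = host
}

// Encode a JSON value as one unpadded base64url JWT segment.
function encodeSegment(value: object): string {
  return Buffer.from(JSON.stringify(value)).toString("base64url");
}

// Hypothetical helper: returns a signed header.payload.signature string.
function createMeetingSignature(input: SignatureInput, nowMs: number = Date.now()): string {
  // Backdate iat by 30 seconds to tolerate small clock skew.
  const iat = Math.floor(nowMs / 1000) - 30;
  const exp = iat + 2 * 60 * 60; // two hours from iat

  const header = encodeSegment({ alg: "HS256", typ: "JWT" });
  const payload = encodeSegment({
    sdkKey: input.clientId,
    mn: input.meetingNumber,
    role: input.role,
    iat,
    exp,
    tokenExp: exp,
  });

  const mac = createHmac("sha256", input.clientSecret)
    .update(`${header}.${payload}`)
    .digest("base64url");
  return `${header}.${payload}.${mac}`;
}
```

Decide `role` on the server from the authenticated user instead of trusting a value sent by the browser.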

## 3) Confirm Lifecycle Order

1. Initialize SDK and register event handlers.
2. Authenticate SDK session/token.
3. Join or start meeting/webinar with role-appropriate credentials.
4. Handle in-meeting events and network/media state updates.
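
This order can be enforced in a single entry function. The sketch assumes a hypothetical `MeetingAdapter` that wraps whichever SDK view you use; its method names, parameter names, and the `"state-change"` event are placeholders, not SDK API names.

```typescript
// Hypothetical join parameters; map them to your SDK version's field names.
interface JoinParams {
  meetingNumber: string;
  password: string;
  userName: string;
  signature: string;
  zak?: string;
}

// Hypothetical wrapper around the SDK client, not the real API.
interface MeetingAdapter {
  init(): Promise<void>;
  on(event: string, handler: (payload: unknown) => void): void;
  join(params: JoinParams): Promise<void>;
}

type JoinRequest = Omit<JoinParams, "signature"> & { role: 0 | 1 };

async function enterMeeting(
  sdk: MeetingAdapter,
  request: JoinRequest,
  fetchSignature: (meetingNumber: string, role: 0 | 1) => Promise<string>,
  onState: (payload: unknown) => void,
): Promise<void> {
  const { role, ...joinFields } = request;

  // Step 1: initialize, then attach handlers before joining so no early event is missed.
  await sdk.init();
  sdk.on("state-change", onState); // placeholder event name

  // Step 2: obtain the backend-generated signature.
  const signature = await fetchSignature(joinFields.meetingNumber, role);

  // Step 3: join or start; step 4 then happens inside onState.
  await sdk.join({ ...joinFields, signature });
}
```

Awaiting each step means a failed init or signature request stops the flow before any join attempt.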

## 4) Confirm Event/State Handling

- Correlate meeting/session state changes with participant identity and role.
- Handle reconnect and waiting-room transitions explicitly.
- Keep callback, promise, and event handlers idempotent so a repeated event does not trigger a duplicate action.
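
One way to make handlers idempotent is to remember the last known state per participant and act only when it changes. The `ParticipantEvent` shape and phase names here are hypothetical; normalize real SDK payloads into something similar.

```typescript
// Hypothetical normalized event, not an SDK payload type.
interface ParticipantEvent {
  participantId: string;
  role: "host" | "attendee";
  phase: "waiting-room" | "in-meeting" | "reconnecting" | "left";
}

// Returns a handler that calls onChange only when role or phase differs
// from the last event seen for that participant.
function createStateTracker(onChange: (event: ParticipantEvent) => void) {
  const lastSeen = new Map<string, string>();

  return (event: ParticipantEvent): boolean => {
    const state = `${event.role}:${event.phase}`;
    if (lastSeen.get(event.participantId) === state) {
      return false; // consecutive duplicate, ignore it
    }
    lastSeen.set(event.participantId, state);
    onChange(event);
    return true;
  };
}
```

Comparing against only the latest state still lets a real `reconnecting` to `in-meeting` transition through, even if the participant was `in-meeting` earlier.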

## 5) Confirm Cleanup + Upgrade Posture

- Leave the meeting and release SDK resources cleanly.
- Remove listeners and subscriptions during component/app teardown.
- Re-check the quarterly minimum-version enforcement window before each release.
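
A minimal teardown sketch that records every listener as it is added, so cleanup cannot miss one. `MeetingHandle` and its `on`/`off`/`leave` methods are assumptions standing in for your SDK version's equivalents.

```typescript
type Handler = (payload: unknown) => void;

// Hypothetical wrapper around the SDK client, not the real API.
interface MeetingHandle {
  on(event: string, handler: Handler): void;
  off(event: string, handler: Handler): void;
  leave(): Promise<void>;
}

function createMeetingScope(client: MeetingHandle) {
  const disposers: Array<() => void> = [];
  let closed = false;

  return {
    // Attach a listener and remember how to detach it.
    listen(event: string, handler: Handler): void {
      client.on(event, handler);
      disposers.push(() => client.off(event, handler));
    },

    // Safe to call more than once; only the first call does any work.
    async teardown(): Promise<void> {
      if (closed) return;
      closed = true;
      try {
        await client.leave();
      } finally {
        // Detach listeners even if leave() rejects.
        disposers.splice(0).forEach((dispose) => dispose());
      }
    },
  };
}
```

Leaving first keeps listeners attached long enough to observe the final state change.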

## 6) Quick Probes

- Init/auth succeeds before join/start attempt.
- Join/start flow completes once on target platform without stale state.
- Core media controls (audio/video/share) respond to expected events.
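
Because each probe depends on the previous one, it can help to run them in order and stop at the first failure. This is a generic sketch; `Probe` and `firstFailingProbe` are hypothetical, and you supply the checks.

```typescript
// Hypothetical probe: resolves true when the check passes.
interface Probe {
  name: string;
  run: () => Promise<boolean>;
}

// Runs probes sequentially; returns the first failing name, or null if all pass.
async function firstFailingProbe(probes: Probe[]): Promise<string | null> {
  for (const probe of probes) {
    let passed: boolean;
    try {
      passed = await probe.run();
    } catch (error) {
      passed = false; // a thrown error counts as a failure
    }
    if (!passed) return probe.name;
  }
  return null;
}
```

Ordering the list as init, join/start, then media keeps a media failure from being blamed when the join never completed.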

## 7) Fast Decision Tree

- 401/signature errors -> check backend signature claims, clock skew, and mismatched app credentials.
- UI loads but cannot join -> check the role, ZAK, password field name (`passWord` in Client View, `password` in Component View), and meeting data.
- Duplicate or missing events -> check for listeners attached multiple times or detached too early.
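
For the signature branch, decoding the token's payload is often enough to separate a claims problem from a clock problem. The claim names checked are `sdkKey`, `mn`, and `role`, and `inspectSignature` is a hypothetical helper.

```typescript
import { Buffer } from "node:buffer";

// Values the caller expects the token to carry.
interface ExpectedClaims {
  clientId: string;
  meetingNumber: string;
  role: number;
}

// Returns a list of problems; it does not verify the HMAC.
function inspectSignature(
  token: string,
  expected: ExpectedClaims,
  nowSec: number = Math.floor(Date.now() / 1000),
): string[] {
  const parts = token.split(".");
  if (parts.length !== 3) return ["not a three-part JWT"];

  let claims: Record<string, unknown>;
  try {
    claims = JSON.parse(Buffer.from(parts[1], "base64url").toString("utf8"));
  } catch (error) {
    return ["payload is not valid JSON"];
  }

  const problems: string[] = [];
  if (claims.sdkKey !== expected.clientId) problems.push("client ID mismatch");
  if (String(claims.mn) !== expected.meetingNumber) problems.push("meeting number mismatch");
  if (Number(claims.role) !== expected.role) problems.push("role mismatch");
  // iat and exp are in seconds; millisecond values show up as a future iat.
  if (Number(claims.iat) > nowSec) problems.push("iat is in the future");
  if (Number(claims.exp) <= nowSec) problems.push("token expired");
  return problems;
}
```

If this returns no problems and the error persists, the Client Secret used for signing is the next suspect.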

## 8) Source Checkpoints

### Official docs

- https://developers.zoom.us/docs/meeting-sdk/web/
- https://marketplacefront.zoom.us/sdk/meeting/web/index.html
- https://marketplacefront.zoom.us/sdk/meeting/web/components/index.html

### Raw docs in repo

- `raw-docs/developers.zoom.us/docs/meeting-sdk/web/`
- `raw-docs/marketplacefront.zoom.us/sdk/meeting-sdk/web/client-view/`
- `raw-docs/marketplacefront.zoom.us/sdk/meeting-sdk/web/component-view/`
