---
name: zoom-meeting-sdk-web
description: |
  Zoom Meeting SDK for Web - Embed Zoom meeting capabilities into web applications. Two integration
  options: Client View (full-page, familiar Zoom UI) and Component View (embeddable, Promise-based API).
  Includes SharedArrayBuffer setup for HD video, gallery view, and virtual backgrounds.
user-invocable: false
triggers:
  - "embed meeting web"
  - "meeting in react"
  - "meeting in nextjs"
  - "meeting in vue"
  - "meeting in angular"
  - "component view"
  - "client view"
  - "web meeting sdk"
  - "javascript meeting"
  - "sharedarraybuffer"
---

# Zoom Meeting SDK (Web)

Embed Zoom meeting capabilities into web applications with two integration options: **Client View** (full-page) or **Component View** (embeddable).

## How to Implement a Custom Video User Interface for a Zoom Meeting in a Web App

Use **Meeting SDK Web Component View**.

Do not use Video SDK for this question unless the user is explicitly building a non-meeting session
product.

Minimal architecture:

```text
Browser page
  -> fetch Meeting SDK signature from backend
  -> ZoomMtgEmbedded.createClient()
  -> client.init({ zoomAppRoot })
  -> client.join({ signature, sdkKey, meetingNumber, userName, password })
  -> apply layout/style/customize options around the embedded meeting container
```

Minimal implementation:

```ts
import ZoomMtgEmbedded from '@zoom/meetingsdk/embedded';

const client = ZoomMtgEmbedded.createClient();

export async function startEmbeddedMeeting(meetingNumber: string, userName: string, password: string) {
  const sigRes = await fetch('/api/signature', {
    method: 'POST',
    headers: { 'Content-Type': 'application/json' },
    body: JSON.stringify({ meetingNumber, role: 0 }),
  });

  if (!sigRes.ok) throw new Error(`signature_fetch_failed:${sigRes.status}`);

  const { signature, sdkKey } = await sigRes.json();

  await client.init({
    zoomAppRoot: document.getElementById('meetingSDKElement')!,
    language: 'en-US',
    patchJsMedia: true,
    leaveOnPageUnload: true,
    customize: {
      video: { isResizable: true, popper: { disableDraggable: false } },
    },
  });

  await client.join({
    signature,
    sdkKey,
    meetingNumber,
    userName,
    password,
  });
}
```

Common failure points:
- wrong route: Video SDK instead of Meeting SDK Component View
- missing backend signature endpoint
- wrong password field (`password` here, not `passWord`)
- missing OBF/ZAK token for meetings outside the app's account
- missing SharedArrayBuffer headers when HD video, gallery view, or virtual backgrounds are expected

## Hard Routing Rule

If the user wants a **custom video user interface for a Zoom meeting in a web app**, route to
**Component View**, not Video SDK.

- **Meeting SDK Component View** = custom UI for a real Zoom meeting
- **Video SDK Web** = custom UI for a non-meeting video session product

For the direct custom-meeting-UI path, start with
[component-view/SKILL.md](component-view/SKILL.md).

## New to Web SDK? Start Here!

**The fastest way to master the SDK:**

1. **Choose Your View** - [Client View vs Component View](#client-view-vs-component-view) - Understand the key architectural differences
2. **Quick Start** - [Client View](#quick-start-client-view) or [Component View](#quick-start-component-view) - Get a working meeting in minutes
3. **SharedArrayBuffer** - [concepts/sharedarraybuffer.md](concepts/sharedarraybuffer.md) - Required for HD video, gallery view, virtual backgrounds
4. **Optional preflight diagnostics** - [../../probe-sdk/SKILL.md](../../probe-sdk/SKILL.md) - Validate browser/device/network before join

**Building a Custom Integration?**
- Component View gives you a Promise-based API and an embeddable UI
- Client View gives you the familiar full-page Zoom experience
- For a custom meeting UI, prefer **Component View** first
- Cross-product routing example: [../../general/use-cases/custom-meeting-ui-web.md](../../general/use-cases/custom-meeting-ui-web.md)
- [Browser Support](concepts/browser-support.md) - Feature matrix by browser
- Exact deep-dive path: [component-view/SKILL.md](component-view/SKILL.md)

**Having issues?**
- Join errors → Check signature generation and password spelling (`passWord` vs `password`)
- HD video not working → Enable SharedArrayBuffer headers
- Complete navigation → [SKILL.md](SKILL.md)

## Prerequisites

- Zoom app with Meeting SDK credentials from [Marketplace](https://marketplace.zoom.us/)
- SDK Key (Client ID) and Secret
- Modern browser (Chrome, Firefox, Safari, Edge)
- Backend auth endpoint for signature generation

> **Need help with authentication?** See the **[zoom-oauth](../../oauth/SKILL.md)** skill for JWT/signature generation.
>
> **Want pre-join diagnostics?** Chain **[probe-sdk](../../probe-sdk/SKILL.md)** before `init()`/`join()` to gate low-readiness environments.

## Optional Preflight Gate (Probe SDK)

In environments where the first join is unreliable, run Probe SDK checks before calling `ZoomMtg.init()` or `client.join()`:

1. Run Probe permissions/device/network diagnostics.
2. Apply readiness policy (`allow`, `warn`, `block`).
3. Continue to the Meeting SDK join only on `allow` or an approved `warn`.
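
A minimal sketch of steps 2 and 3. The input fields (`permissionsGranted`, `hasMicrophone`, `networkOk`), both function names, and the policy itself are assumptions for illustration, not Probe SDK output; map your real diagnostics onto them.

```javascript
// Hypothetical input shape and policy: adapt both to your Probe SDK results
function evaluateReadiness({ permissionsGranted, hasMicrophone, networkOk }) {
  if (!permissionsGranted || !hasMicrophone) return 'block'; // Join is unlikely to be usable
  if (!networkOk) return 'warn';                             // Usable, but degraded
  return 'allow';
}

// Join on 'allow', or on 'warn' only after explicit approval
function canJoin(verdict, warnApproved = false) {
  return verdict === 'allow' || (verdict === 'warn' && warnApproved);
}
```

Keeping the verdict separate from the join decision lets the UI show a warning and ask for confirmation before any Meeting SDK call is made.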

See [../../probe-sdk/SKILL.md](../../probe-sdk/SKILL.md) and [../../general/use-cases/probe-sdk-preflight-readiness-gate.md](../../general/use-cases/probe-sdk-preflight-readiness-gate.md).

## Client View vs Component View

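**CRITICAL DIFFERENCE**: These are two separate APIs. The entry object, call style, password parameter, and event registration all differ, so code for one view does not run against the other.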

| Aspect | Client View | Component View |
|--------|-------------|----------------|
| **Object** | `ZoomMtg` (global singleton) | `ZoomMtgEmbedded.createClient()` (instance) |
| **API Style** | Callbacks | Promises |
| **UI** | Full-page takeover | Embeddable in any container |
| **Password param** | `passWord` (capital W) | `password` (lowercase) |
| **Events** | `inMeetingServiceListener()` | `on()`/`off()` |
| **Import (npm)** | `import { ZoomMtg } from '@zoom/meetingsdk'` | `import ZoomMtgEmbedded from '@zoom/meetingsdk/embedded'` |
| **CDN** | `zoom-meeting-{VERSION}.min.js` | `zoom-meeting-embedded-{VERSION}.min.js` |
| **Best For** | Quick integration, standard Zoom UI | Custom layouts, React/Vue apps |
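
If one codebase supports both views, the password spelling can be handled in a single place. A minimal sketch; `buildJoinOptions` and the `'client'`/`'component'` labels are hypothetical names, not part of the SDK.

```javascript
// Hypothetical helper: emit the password key each view expects
function buildJoinOptions(view, { password, ...common }) {
  if (view === 'client') return { ...common, passWord: password }; // Capital W
  if (view === 'component') return { ...common, password };        // Lowercase
  throw new Error(`unknown_view:${view}`);
}
```

Client View callers still add their own `success` and `error` callbacks to the returned object.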

### When to Use Which

**Use Client View when:**
- You want the familiar Zoom meeting interface
- Quick integration takes priority over customization
- A full-page meeting experience is acceptable

**Use Component View when:**
- You need to embed meetings in a specific area of your page
- You are building a React/Vue/Angular application
- You want Promise-based async/await syntax
- Custom positioning and resizing are required

## Installation

### NPM (Recommended)

```bash
npm install @zoom/meetingsdk --save
```

### CDN

```html
<!-- Dependencies (required for both views) -->
<script src="https://source.zoom.us/{VERSION}/lib/vendor/react.min.js"></script>
<script src="https://source.zoom.us/{VERSION}/lib/vendor/react-dom.min.js"></script>
<script src="https://source.zoom.us/{VERSION}/lib/vendor/redux.min.js"></script>
<script src="https://source.zoom.us/{VERSION}/lib/vendor/redux-thunk.min.js"></script>
<script src="https://source.zoom.us/{VERSION}/lib/vendor/lodash.min.js"></script>

<!-- Client View -->
<script src="https://source.zoom.us/zoom-meeting-{VERSION}.min.js"></script>

<!-- OR Component View -->
<script src="https://source.zoom.us/zoom-meeting-embedded-{VERSION}.min.js"></script>
```

Replace `{VERSION}` with the [latest version](https://www.npmjs.com/package/@zoom/meetingsdk) (e.g., `3.11.0`).
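
To keep the version in one place, the same URLs can be built and injected from script. A minimal sketch using the URL patterns listed above; `cdnScriptUrls`, `injectScripts`, and the `'component'` label are hypothetical names.

```javascript
const VENDOR_LIBS = ['react', 'react-dom', 'redux', 'redux-thunk', 'lodash'];

// Hypothetical helper: dependencies first, SDK bundle last
function cdnScriptUrls(version, view) {
  const bundle = view === 'component' ? 'zoom-meeting-embedded' : 'zoom-meeting';
  return [
    ...VENDOR_LIBS.map((name) => `https://source.zoom.us/${version}/lib/vendor/${name}.min.js`),
    `https://source.zoom.us/${bundle}-${version}.min.js`,
  ];
}

// Hypothetical helper: append one <script> tag per URL
function injectScripts(urls, doc = document) {
  for (const src of urls) {
    const script = doc.createElement('script');
    script.src = src;
    script.async = false; // Injected scripts then execute in insertion order
    doc.head.appendChild(script);
  }
}
```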

## Quick Start (Client View)

```javascript
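import { ZoomMtg } from '@zoom/meetingsdk';

// Step 0: Fetch a signature from your auth endpoint ('/api/signature' is a placeholder route;
// top-level await assumes this file is loaded as an ES module)
const sigRes = await fetch('/api/signature', {
  method: 'POST',
  headers: { 'Content-Type': 'application/json' },
  body: JSON.stringify({ meetingNumber: '1234567890', role: 0 }),
});
if (!sigRes.ok) throw new Error(`signature_fetch_failed:${sigRes.status}`);
const { signature } = await sigRes.json();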

// Step 1: Check browser compatibility
console.log('System requirements:', ZoomMtg.checkSystemRequirements());

// Step 2: Preload WebAssembly for faster initialization
ZoomMtg.preLoadWasm();
ZoomMtg.prepareWebSDK();

// Step 3: Load language files (MUST complete before init)
ZoomMtg.i18n.load('en-US');
ZoomMtg.i18n.onLoad(() => {
  
  // Step 4: Initialize SDK
  ZoomMtg.init({
    leaveUrl: 'https://yoursite.com/meeting-ended',
    disableCORP: !window.crossOriginIsolated, // Auto-detect SharedArrayBuffer
    patchJsMedia: true,           // Auto-apply media dependency fixes
    leaveOnPageUnload: true,      // Clean up when page unloads
    externalLinkPage: './external.html', // Page for external links
    success: () => {
      
      // Step 5: Join meeting (note: passWord with capital W!)
      ZoomMtg.join({
        signature: signature,       // From your auth endpoint
        meetingNumber: '1234567890',
        userName: 'User Name',
        passWord: 'meeting-password', // Capital W!
        success: (res) => {
          console.log('Joined meeting:', res);
          
          // Post-join: Get meeting info
          ZoomMtg.getAttendeeslist({});
          ZoomMtg.getCurrentUser({
            success: (res) => console.log('Current user:', res.result.currentUser)
          });
        },
        error: (err) => {
          console.error('Join error:', err);
        }
      });
    },
    error: (err) => {
      console.error('Init error:', err);
    }
  });
});
```

## Quick Start (Component View)

```javascript
import ZoomMtgEmbedded from '@zoom/meetingsdk/embedded';

// Create client instance (do this ONCE, not on every render!)
const client = ZoomMtgEmbedded.createClient();

async function startMeeting() {
  try {
    // Initialize with container element
    await client.init({
      zoomAppRoot: document.getElementById('meetingSDKElement'),
      language: 'en-US',
      debug: true,                  // Enable debug logging
      patchJsMedia: true,           // Auto-apply media fixes
      leaveOnPageUnload: true,      // Clean up on page unload
    });

    // Join meeting (note: password lowercase!)
    await client.join({
      signature: signature,          // From your auth endpoint
      sdkKey: SDK_KEY,
      meetingNumber: '1234567890',
      userName: 'User Name',
      password: 'meeting-password',  // Lowercase!
    });
    
    console.log('Joined successfully!');
  } catch (error) {
    console.error('Failed to join:', error);
  }
}
```

## Authentication Endpoint (Required)

Both views require a JWT signature from a backend server. **Never expose your SDK Secret in frontend code!**

```bash
# Clone Zoom's official auth endpoint
git clone https://github.com/zoom/meetingsdk-auth-endpoint-sample --depth 1
cd meetingsdk-auth-endpoint-sample
cp .env.example .env
# Edit .env with your SDK Key and Secret
npm install && npm run start
```

### Signature Generation

The signature encodes:
- `sdkKey` (or `clientId` for newer apps)
- `meetingNumber` (stored in the JWT as the `mn` claim)
- `role` (0 = participant, 1 = host)
- `iat` (issued at timestamp)
- `exp` (expiration timestamp)
- `tokenExp` (token expiration)
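
A minimal server-side sketch of how these fields can become a signed JWT, using only Node's `crypto` module. The function name is hypothetical. It uses the HS256 algorithm, the `mn` claim name for the meeting number, and a two-hour lifetime.

```javascript
const { createHmac } = require('node:crypto');

const encodeSegment = (obj) => Buffer.from(JSON.stringify(obj)).toString('base64url');

// Hypothetical helper: run on the server only, since it needs the SDK Secret
function generateSignature({ sdkKey, sdkSecret, meetingNumber, role, now = Date.now() }) {
  if (role !== 0 && role !== 1) throw new Error('role must be 0 (participant) or 1 (host)');

  const iat = Math.floor(now / 1000); // JWT timestamps are in seconds
  const exp = iat + 2 * 60 * 60;      // Two-hour lifetime

  const header = { alg: 'HS256', typ: 'JWT' }; // HMAC-SHA256
  const payload = { sdkKey, mn: meetingNumber, role, iat, exp, tokenExp: exp };

  const unsigned = `${encodeSegment(header)}.${encodeSegment(payload)}`;
  const mac = createHmac('sha256', sdkSecret).update(unsigned).digest('base64url');
  return `${unsigned}.${mac}`;
}
```

In production, decide `role` on the server from the authenticated user instead of trusting the value sent by the browser.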

> **IMPORTANT (March 2026)**: Apps joining meetings outside their account will require an App Privilege Token (OBF, short for "On Behalf Of") or a ZAK token. See [Authorization Requirements](#authorization-requirements-2026-update).

## Core Workflow

```
┌─────────────────┐    ┌─────────────────┐    ┌─────────────────┐
│   Get Signature │───►│   init()        │───►│   join()        │
│   (from backend)│    │   (SDK setup)   │    │   (enter mtg)   │
└─────────────────┘    └─────────────────┘    └─────────────────┘
                              │                       │
                              ▼                       ▼
                       success/error            success/error
                        callback                 callback
                     (or Promise resolve)    (or Promise resolve)
```
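
Client View reports each step through `success`/`error` callbacks, which nest quickly. One way to flatten the workflow is to wrap each call in a Promise. A minimal sketch, assuming each call invokes exactly one of the two callbacks; `callbackToPromise`, `initAndJoin`, and `getSignature` are hypothetical names.

```javascript
// Hypothetical helper: adapt a { success, error } style call to a Promise
function callbackToPromise(method, options) {
  return new Promise((resolve, reject) => {
    method({ ...options, success: resolve, error: reject });
  });
}

// Hypothetical helper: signature -> init() -> join(), stopping at the first failure
async function initAndJoin(zoomMtg, getSignature, initOptions, joinOptions) {
  const signature = await getSignature();
  await callbackToPromise((opts) => zoomMtg.init(opts), initOptions);
  return callbackToPromise((opts) => zoomMtg.join(opts), { ...joinOptions, signature });
}
```

Pass `ZoomMtg` as the first argument; a single `try`/`catch` around the call then covers all three steps.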

## Client View API Reference

### ZoomMtg.init() - Key Options

```javascript
ZoomMtg.init({
  // Required
  leaveUrl: string,              // URL to redirect after leaving

  // Display Options
  showMeetingHeader: boolean,    // Show meeting number/topic (default: true)
  disableInvite: boolean,        // Hide invite button (default: false)
  disableRecord: boolean,        // Hide record button (default: false)
  disableJoinAudio: boolean,     // Hide join audio option (default: false)
  disablePreview: boolean,       // Skip A/V preview (default: false)
  
  // HD Video (requires SharedArrayBuffer)
  enableHD: boolean,             // Enable 720p (default: true for >=2.8.0)
  enableFullHD: boolean,         // Enable 1080p for webinars (default: false)
  
  // View Options
  defaultView: 'gallery' | 'speaker' | 'multiSpeaker',
  
  // Feature Toggles
  isSupportChat: boolean,        // Enable chat (default: true)
  isSupportCC: boolean,          // Enable closed captions (default: true)
  isSupportBreakout: boolean,    // Enable breakout rooms (default: true)
  isSupportPolling: boolean,     // Enable polling (default: true)
  isSupportQA: boolean,          // Enable Q&A for webinars (default: true)
  
  // Cross-Origin
  disableCORP: boolean,          // For dev without COOP/COEP headers
  
  // Callbacks
  success: Function,
  error: Function,
});
```

### ZoomMtg.join() - Key Options

```javascript
ZoomMtg.join({
  // Required
  signature: string,             // JWT signature from backend
  meetingNumber: string | number,
  userName: string,
  
  // Authentication
  passWord: string,              // Meeting password (capital W!)
  zak: string,                   // Host's ZAK token (required to start a meeting as host)
  tk: string,                    // Registration token (if required)
  obfToken: string,              // App Privilege Token (for 2026 requirement)
  
  // Optional
  userEmail: string,             // Required for webinars
  customerKey: string,           // Custom identifier (max 36 chars)
  
  // Callbacks
  success: Function,
  error: Function,
});
```

### Event Listeners (Client View)

```javascript
// User events
ZoomMtg.inMeetingServiceListener('onUserJoin', (data) => {
  console.log('User joined:', data);
});

ZoomMtg.inMeetingServiceListener('onUserLeave', (data) => {
  console.log('User left:', data);
  // data.reasonCode values:
  // 0: OTHER
  // 1: HOST_ENDED_MEETING
  // 2: SELF_LEAVE_FROM_IN_MEETING
  // 3: SELF_LEAVE_FROM_WAITING_ROOM
  // 4: SELF_LEAVE_FROM_WAITING_FOR_HOST_START
  // 5: MEETING_TRANSFER
  // 6: KICK_OUT_FROM_MEETING
  // 7: KICK_OUT_FROM_WAITING_ROOM
  // 8: LEAVE_FROM_DISCLAIMER
});

ZoomMtg.inMeetingServiceListener('onUserUpdate', (data) => {
  console.log('User updated:', data);
});

// Meeting status
ZoomMtg.inMeetingServiceListener('onMeetingStatus', (data) => {
  // status: 1=connecting, 2=connected, 3=disconnected, 4=reconnecting
  console.log('Meeting status:', data.status);
});

// Waiting room
ZoomMtg.inMeetingServiceListener('onUserIsInWaitingRoom', (data) => {
  console.log('User in waiting room:', data);
});

// Active speaker detection
ZoomMtg.inMeetingServiceListener('onActiveSpeaker', (data) => {
  // [{userId: number, userName: string}]
  console.log('Active speaker:', data);
});

// Network quality monitoring
ZoomMtg.inMeetingServiceListener('onNetworkQualityChange', (data) => {
  // {level: 0-5, userId, type: 'uplink'}
  // 0-1 = bad, 2 = normal, 3-5 = good
  if (data.level <= 1) {
    console.warn('Poor network quality');
  }
});

// Join performance metrics
ZoomMtg.inMeetingServiceListener('onJoinSpeed', (data) => {
  console.log('Join speed metrics:', data);
  // Useful for performance monitoring dashboards
});

// Chat
ZoomMtg.inMeetingServiceListener('onReceiveChatMsg', (data) => {
  console.log('Chat message:', data);
});

// Recording
ZoomMtg.inMeetingServiceListener('onRecordingChange', (data) => {
  console.log('Recording status:', data);
});

// Screen sharing
ZoomMtg.inMeetingServiceListener('onShareContentChange', (data) => {
  console.log('Share content changed:', data);
});

// Transcription (requires "save closed captions" enabled)
ZoomMtg.inMeetingServiceListener('onReceiveTranscriptionMsg', (data) => {
  console.log('Transcription:', data);
});

// Breakout room status
ZoomMtg.inMeetingServiceListener('onRoomStatusChange', (data) => {
  // status: 2=InProgress, 3=Closing, 4=Closed
  console.log('Breakout room status:', data);
});
```
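
Several of these payloads carry numeric codes. A small sketch that turns them into readable labels for logs or UI, using the values from the comments above; the helper names and the `UNKNOWN` fallback are hypothetical.

```javascript
// Index = data.reasonCode from onUserLeave
const LEAVE_REASONS = [
  'OTHER',
  'HOST_ENDED_MEETING',
  'SELF_LEAVE_FROM_IN_MEETING',
  'SELF_LEAVE_FROM_WAITING_ROOM',
  'SELF_LEAVE_FROM_WAITING_FOR_HOST_START',
  'MEETING_TRANSFER',
  'KICK_OUT_FROM_MEETING',
  'KICK_OUT_FROM_WAITING_ROOM',
  'LEAVE_FROM_DISCLAIMER',
];

// Key = data.status from onMeetingStatus
const MEETING_STATUS = { 1: 'connecting', 2: 'connected', 3: 'disconnected', 4: 'reconnecting' };

// Hypothetical helpers: fall back to the raw code for values not listed here
const leaveReason = (code) => LEAVE_REASONS[code] ?? `UNKNOWN(${code})`;
const meetingStatus = (code) => MEETING_STATUS[code] ?? `UNKNOWN(${code})`;

// data.level from onNetworkQualityChange: 0-1 bad, 2 normal, 3-5 good
function networkQuality(level) {
  if (level <= 1) return 'bad';
  return level === 2 ? 'normal' : 'good';
}
```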

### Common Methods (Client View)

```javascript
// Get current user info
ZoomMtg.getCurrentUser({
  success: (res) => console.log(res.result.currentUser)
});

// Get all attendees
ZoomMtg.getAttendeeslist({});

// Audio/Video control
ZoomMtg.mute({ userId, mute: true });
ZoomMtg.muteAll({ muteAll: true });

// Chat
ZoomMtg.sendChat({ message: 'Hello!', userId: 0 }); // 0 = everyone

// Leave/End
ZoomMtg.leaveMeeting({});
ZoomMtg.endMeeting({});

// Host controls
ZoomMtg.makeHost({ userId });
ZoomMtg.makeCoHost({ oderId });
ZoomMtg.expel({ userId });  // Remove participant
ZoomMtg.putOnHold({ oderId, bHold: true });

// Breakout rooms
ZoomMtg.createBreakoutRoom({ rooms: [...] });
ZoomMtg.openBreakoutRooms({});
ZoomMtg.closeBreakoutRooms({});

// Virtual background
ZoomMtg.setVirtualBackground({ imageUrl: '...' });
```

## Component View API Reference

### client.init() - Key Options

```javascript
await client.init({
  // Required
  zoomAppRoot: HTMLElement,      // Container element

  // Display
  language: string,              // e.g., 'en-US'
  debug: boolean,                // Enable debug logging (default: false)
  
  // Media
  patchJsMedia: boolean,         // Auto-apply media fixes (default: false)
  leaveOnPageUnload: boolean,    // Clean up on page unload (default: false)
  
  // Video
  enableHD: boolean,             // Enable 720p
  enableFullHD: boolean,         // Enable 1080p
  
  // Customization
  customize: {
    video: {
      isResizable: boolean,
      viewSizes: { default: { width, height } }
    },
    meetingInfo: ['topic', 'host', 'mn', 'pwd', 'telPwd', 'invite', 'participant', 'dc', 'enctype'],
    toolbar: {
      buttons: [
        {
          text: 'Custom Button',
          className: 'custom-btn',
          onClick: () => {
            console.log('Custom button clicked');
          }
        }
      ]
    }
  },
  
  // For ZFG
  webEndpoint: string,
  assetPath: string,             // Custom path for AV libraries (self-hosting)
});
```

### client.join() - Key Options

```javascript
await client.join({
  // Required
  signature: string,
  sdkKey: string,
  meetingNumber: string | number,
  userName: string,
  
  // Authentication  
  password: string,              // Lowercase! (different from Client View)
  zak: string,                   // Host's ZAK token
  tk: string,                    // Registration token
  
  // Optional
  userEmail: string,
});
```

### Event Listeners (Component View)

```javascript
// Connection state
client.on('connection-change', (payload) => {
  // payload.state: 'Connecting', 'Connected', 'Reconnecting', 'Closed'
  console.log('Connection:', payload.state);
});

// User events
client.on('user-added', (payload) => {
  console.log('Users added:', payload);
});

client.on('user-removed', (payload) => {
  console.log('Users removed:', payload);
});

client.on('user-updated', (payload) => {
  console.log('Users updated:', payload);
});

// Active speaker
client.on('active-speaker', (payload) => {
  console.log('Active speaker:', payload);
});

// Video state
client.on('video-active-change', (payload) => {
  console.log('Video active:', payload);
});

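// Unsubscribe: off() needs the same function reference that was passed to on()
const handler = (payload) => console.log('Connection:', payload.state);
client.on('connection-change', handler);
client.off('connection-change', handler);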
```
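
When a component registers several listeners, it helps to keep the handler references together so they can all be removed at once. A minimal sketch built only on `on()`/`off()`; `subscribeAll` is a hypothetical name.

```javascript
// Hypothetical helper: register a map of handlers and return one cleanup function
function subscribeAll(client, handlers) {
  const entries = Object.entries(handlers);
  for (const [event, fn] of entries) client.on(event, fn);
  return () => {
    for (const [event, fn] of entries) client.off(event, fn);
  };
}
```

In React, the returned function can serve directly as a `useEffect` cleanup: `return subscribeAll(client, { 'user-added': onUserAdded })`.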

### Common Methods (Component View)

```javascript
// Get current user
const currentUser = client.getCurrentUser();

// Get all participants
const participants = client.getParticipantsList();

// Audio control
await client.mute(true);
await client.muteAudio(userId, true);

// Video control
await client.muteVideo(userId, true);

// Leave
client.leaveMeeting();

// End (host only)
client.endMeeting();
```

## SharedArrayBuffer (CRITICAL for HD)

SharedArrayBuffer enables advanced features:
- 720p/1080p video
- Gallery view
- Virtual backgrounds
- Background noise suppression

### Enable with HTTP Headers

```
Cross-Origin-Opener-Policy: same-origin
Cross-Origin-Embedder-Policy: require-corp
```
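
One way to send these headers from a Node server, assuming an Express-style `(req, res, next)` middleware chain; `crossOriginIsolation` is a hypothetical name.

```javascript
// Hypothetical middleware: mark responses as eligible for cross-origin isolation
function crossOriginIsolation(req, res, next) {
  res.setHeader('Cross-Origin-Opener-Policy', 'same-origin');
  res.setHeader('Cross-Origin-Embedder-Policy', 'require-corp');
  next();
}
```

Consider mounting it only on the meeting route: under `require-corp`, the browser blocks cross-origin subresources that do not opt in through CORS or `Cross-Origin-Resource-Policy`. The page must also be served from a secure context (HTTPS or `localhost`).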

### Verify in Browser

```javascript
if (typeof SharedArrayBuffer === 'function') {
  console.log('SharedArrayBuffer enabled!');
} else {
  console.warn('HD features will be limited');
}

// Or check cross-origin isolation
console.log('Cross-origin isolated:', window.crossOriginIsolated);
```

### Platform-Specific Setup

See [concepts/sharedarraybuffer.md](concepts/sharedarraybuffer.md) for:
- Vercel, Netlify, AWS CloudFront configuration
- nginx/Apache configuration
- Service worker fallback for GitHub Pages

### Development Setup (Two-Server Pattern)

The official samples use a **two-server pattern** for development because COOP/COEP headers can break navigation:

```javascript
// Server 1: Main app (port 9999) - NO isolation headers
// Serves index.html, navigation works normally

// Server 2: Meeting page (port 9998) - WITH isolation headers
// Serves meeting.html with SharedArrayBuffer support

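// Main server proxies to meeting server
// (variable name is illustrative; option keys depend on your dev server)
const devServerOptions = {
  proxy: [{
    path: '/meeting.html',
    target: 'http://YOUR_MEETING_SERVER_HOST:9998/'
  }]
};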
```
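
The same pattern can be sketched with Node's built-in `http` module instead of a dev server. The function names, the inline HTML, and the `127.0.0.1` upstream host are assumptions for illustration; this is not the official samples' implementation.

```javascript
const http = require('node:http');

// Hypothetical Server 2: meeting page WITH isolation headers
function createMeetingServer() {
  return http.createServer((req, res) => {
    res.writeHead(200, {
      'Content-Type': 'text/html',
      'Cross-Origin-Opener-Policy': 'same-origin',
      'Cross-Origin-Embedder-Policy': 'require-corp',
    });
    res.end('<div id="meetingSDKElement"></div>'); // Placeholder page
  });
}

// Hypothetical Server 1: main app, proxies only /meeting.html
function createMainServer(meetingPort) {
  return http.createServer((req, res) => {
    if (req.url.split('?')[0] !== '/meeting.html') {
      res.writeHead(200, { 'Content-Type': 'text/html' }); // No isolation headers
      res.end('<a href="/meeting.html">Join</a>');         // Placeholder page
      return;
    }
    const upstream = http.request(
      { host: '127.0.0.1', port: meetingPort, path: req.url, method: req.method }, // Assumed host
      (upstreamRes) => {
        res.writeHead(upstreamRes.statusCode, upstreamRes.headers); // Forwards COOP/COEP
        upstreamRes.pipe(res);
      }
    );
    upstream.on('error', () => {
      if (!res.headersSent) res.writeHead(502);
      res.end();
    });
    req.pipe(upstream);
  });
}
```

Start both with `createMeetingServer().listen(9998)` and `createMainServer(9998).listen(9999)`.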

**Vite config with headers:**
```typescript
// vite.config.ts
import { defineConfig } from 'vite';

export default defineConfig({
  server: {
    headers: {
      'Cross-Origin-Embedder-Policy': 'require-corp',
      'Cross-Origin-Opener-Policy': 'same-origin',
    }
  }
});
```

## Common Issues & Solutions

| Issue | Solution |
|-------|----------|
| **Join fails with signature error** | Verify signature generation, check `sdkKey` format |
| **"passWord" typo** | Client View uses `passWord` (capital W), Component View uses `password` |
| **No HD video** | Enable SharedArrayBuffer headers, check browser support |
| **Callbacks not firing** | Ensure `inMeetingServiceListener` called after init success |
| **Virtual background not working** | Requires SharedArrayBuffer + Chrome/Edge |
| **Screen share fails on Safari** | Safari 17+ with macOS 14+ required for client view |

**Complete troubleshooting**: [troubleshooting/common-issues.md](troubleshooting/common-issues.md)

## Browser Support Matrix

| Feature | Chrome | Firefox | Safari | Edge | iOS | Android |
|---------|--------|---------|--------|------|-----|---------|
| 720p (receive) | Yes | Yes | Yes | Yes | Yes | Yes |
| 720p (send) | Yes* | Yes* | Yes* | Yes* | Yes* | Yes* |
| Virtual background | Yes | Yes | No | Yes | No | No |
| Screen share (send) | Yes | Yes | Safari 17+ | Yes | No | No |
| Gallery view | Yes | Yes | Yes** | Yes | Yes | Yes |

\* Requires SharedArrayBuffer

\*\* Safari 17+ with macOS Sonoma (14)

See [concepts/browser-support.md](concepts/browser-support.md) for the complete matrix.

## Authorization Requirements (2026 Update)

> **IMPORTANT**: Beginning **March 2, 2026**, apps joining meetings outside their account must be authorized.

### Options

1. **App Privilege Token (OBF)** - Recommended for bots
   ```javascript
   ZoomMtg.join({
     // ...other join options
     obfToken: 'your-app-privilege-token'
   });
   ```

2. **ZAK Token** - For host operations
   ```javascript
   ZoomMtg.join({
     // ...other join options
     zak: 'host-zak-token'
   });
   ```
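
A sketch of choosing between the two options before calling `join()`. The `authFields` name, its inputs, and the preference for OBF over ZAK for non-host joins are assumptions based on the notes above; confirm the exact rules for your app type in Zoom's documentation.

```javascript
// Hypothetical helper: pick the token field to merge into the join options
function authFields({ isHost, externalMeeting, zak, obfToken }) {
  if (isHost) {
    if (!zak) throw new Error('missing_zak'); // Host operations use ZAK
    return { zak };
  }
  if (externalMeeting) {
    if (obfToken) return { obfToken }; // Assumption: prefer OBF when both are available
    if (zak) return { zak };
    throw new Error('missing_obf_or_zak'); // Fail before calling join()
  }
  return {}; // Same-account participant: no extra token
}
```

Spread the result into the call, for example `ZoomMtg.join({ ...joinOptions, ...authFields(context) })`.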

## Zoom for Government (ZFG)

### Option 1: ZFG-specific NPM Package

```json
{
  "dependencies": {
    "@zoom/meetingsdk": "3.11.2-zfg"
  }
}
```

### Option 2: Configure ZFG Endpoints

**Client View:**
```javascript
ZoomMtg.setZoomJSLib('https://source.zoomgov.com/{VERSION}/lib', '/av');
ZoomMtg.init({
  webEndpoint: 'www.zoomgov.com',
  // ...other init options
});
```

**Component View:**
```javascript
await client.init({
  webEndpoint: 'www.zoomgov.com',
  assetPath: 'https://source.zoomgov.com/{VERSION}/lib/av',
  // ...other init options
});
```

## China CDN

```javascript
// Set before preLoadWasm()
ZoomMtg.setZoomJSLib('https://jssdk.zoomus.cn/{VERSION}/lib', '/av');
```
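
Apps that deploy to more than one region can derive these values from a single table. A minimal sketch using the hosts shown in this guide; `regionConfig` and the region labels are hypothetical.

```javascript
// Hypothetical region labels; hosts come from the CDN, ZFG, and China sections
const REGIONS = {
  global: { assetHost: 'source.zoom.us' },
  zfg: { assetHost: 'source.zoomgov.com', webEndpoint: 'www.zoomgov.com' },
  china: { assetHost: 'jssdk.zoomus.cn' },
};

function regionConfig(region, version) {
  const entry = REGIONS[region];
  if (!entry) throw new Error(`unknown_region:${region}`);
  const libUrl = `https://${entry.assetHost}/${version}/lib`;
  return {
    libUrl,                    // Client View: ZoomMtg.setZoomJSLib(libUrl, '/av')
    assetPath: region === 'zfg' ? `${libUrl}/av` : undefined, // Component View init option for ZFG
    initOptions: entry.webEndpoint ? { webEndpoint: entry.webEndpoint } : {},
  };
}
```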

## React Integration

### Official Pattern (from zoom/meetingsdk-react-sample)

The official React sample uses **imperative initialization** rather than React hooks:

```tsx
import { ZoomMtg } from '@zoom/meetingsdk';

// Preload at module level (outside component)
ZoomMtg.preLoadWasm();
ZoomMtg.prepareWebSDK();

function App() {
  const authEndpoint = import.meta.env.VITE_AUTH_ENDPOINT;
  const meetingNumber = '';
  const passWord = '';
  const role = 0;
  const userName = 'React User';

  const getSignature = async () => {
    const response = await fetch(authEndpoint, {
      method: 'POST',
      headers: { 'Content-Type': 'application/json' },
      body: JSON.stringify({
        meetingNumber,
        role,
      }),
    });
    const data = await response.json();
    startMeeting(data.signature);
  };

  const startMeeting = (signature: string) => {
    document.getElementById('zmmtg-root')!.style.display = 'block';

    ZoomMtg.init({
      leaveUrl: window.location.origin,
      patchJsMedia: true,
      leaveOnPageUnload: true,
      success: () => {
        ZoomMtg.join({
          signature,
          meetingNumber,
          userName,
          passWord,
          success: (res) => console.log('Joined:', res),
          error: (err) => console.error('Join error:', err),
        });
      },
      error: (err) => console.error('Init error:', err),
    });
  };

  return (
    <button onClick={getSignature}>Join Meeting</button>
  );
}
```

### React Gotchas (from official samples)

| Issue | Problem | Solution |
|-------|---------|----------|
| **Client Recreation** | `createClient()` in component body runs every render | Use `useRef` to persist client |
| **No useEffect** | Official sample doesn't use React lifecycle hooks | SDK's `leaveOnPageUnload` handles cleanup |
| **Direct DOM** | Sample uses `getElementById` | Use `useRef<HTMLDivElement>` in production |
| **No Error State** | Silent failures | Add `useState` for error handling |
| **Module-Scope Side Effects** | `preLoadWasm()` at top level may cause issues with SSR | Load the SDK in the browser only (e.g., dynamic `import()` inside `useEffect`) |
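
The client recreation and SSR rows can both be handled by loading the SDK lazily and caching the client. A minimal sketch for Component View; `getZoomClient` and its `load` parameter are hypothetical names.

```javascript
let clientPromise = null;

// Hypothetical helper: import the SDK only in the browser and create the client once
function getZoomClient(load = () => import('@zoom/meetingsdk/embedded')) {
  if (typeof window === 'undefined') {
    return Promise.reject(new Error('zoom_sdk_requires_browser')); // Server render
  }
  clientPromise ??= load()
    .then((mod) => mod.default.createClient())
    .catch((err) => {
      clientPromise = null; // Allow a retry after a failed load
      throw err;
    });
  return clientPromise;
}
```

Caching the Promise rather than the client means concurrent callers share a single import and a single `createClient()` call.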

### Production-Ready React Pattern

```tsx
import { useEffect, useRef, useState, useCallback } from 'react';
import ZoomMtgEmbedded from '@zoom/meetingsdk/embedded';

type ZoomClient = ReturnType<typeof ZoomMtgEmbedded.createClient>;

interface Props {
  meetingNumber: string;
  password: string;
  userName: string;
}

function ZoomMeeting({ meetingNumber, password, userName }: Props) {
  const clientRef = useRef<ZoomClient | null>(null);
  const containerRef = useRef<HTMLDivElement>(null);
  const [isJoining, setIsJoining] = useState(false);
  const [error, setError] = useState<string | null>(null);

  // Create client once
  useEffect(() => {
    if (!clientRef.current) {
      clientRef.current = ZoomMtgEmbedded.createClient();
    }
  }, []);

  const joinMeeting = useCallback(async () => {
    if (!clientRef.current || !containerRef.current) return;
    
    setIsJoining(true);
    setError(null);

    try {
      // Get signature from your backend
      const response = await fetch('/api/signature', {
        method: 'POST',
        headers: { 'Content-Type': 'application/json' },
        body: JSON.stringify({ meetingNumber, role: 0 }),
      });
      if (!response.ok) throw new Error(`signature_fetch_failed:${response.status}`);
      const { signature, sdkKey } = await response.json();
      
      await clientRef.current.init({
        zoomAppRoot: containerRef.current,
        language: 'en-US',
        patchJsMedia: true,
        leaveOnPageUnload: true,
      });

      await clientRef.current.join({
        signature,
        sdkKey,
        meetingNumber,
        password,
        userName,
      });
    } catch (err) {
      setError(err instanceof Error ? err.message : 'Failed to join');
    } finally {
      setIsJoining(false);
    }
  }, [meetingNumber, password, userName]);

  return (
    <div>
      <div ref={containerRef} style={{ width: '100%', height: '500px' }} />
      <button onClick={joinMeeting} disabled={isJoining}>
        {isJoining ? 'Joining...' : 'Join Meeting'}
      </button>
      {error && <div className="error">{error}</div>}
    </div>
  );
}
```

### Environment Variables (Vite)

```bash
# .env.local
VITE_AUTH_ENDPOINT=http://YOUR_AUTH_SERVER_HOST:4000
VITE_SDK_KEY=your_sdk_key
```

```tsx
const authEndpoint = import.meta.env.VITE_AUTH_ENDPOINT;
const sdkKey = import.meta.env.VITE_SDK_KEY;
```

## Detailed References

### Core Documentation
- **[SKILL.md](SKILL.md)** - Complete navigation guide
- **[client-view/SKILL.md](client-view/SKILL.md)** - Full Client View reference
- **[component-view/SKILL.md](component-view/SKILL.md)** - Full Component View reference

### Concepts
- **[concepts/sharedarraybuffer.md](concepts/sharedarraybuffer.md)** - HD video requirements
- **[concepts/browser-support.md](concepts/browser-support.md)** - Feature matrix by browser

### Troubleshooting
- **[troubleshooting/error-codes.md](troubleshooting/error-codes.md)** - All SDK error codes
- **[troubleshooting/common-issues.md](troubleshooting/common-issues.md)** - Quick diagnostics

### Examples
- **[client-view/SKILL.md](client-view/SKILL.md)** - Complete Client View guide
- **[component-view/SKILL.md](component-view/SKILL.md)** - Component View React integration

## Helper Utilities

### Extract Meeting Number from Invite Link

```javascript
// Users can paste full Zoom invite links
document.getElementById('meeting_number').addEventListener('input', (e) => {
  // Extract meeting number (9-11 digits)
  let meetingNumber = e.target.value.replace(/([^0-9])+/i, '');
  if (meetingNumber.match(/([0-9]{9,11})/)) {
    meetingNumber = meetingNumber.match(/([0-9]{9,11})/)[1];
  }
  
  // Auto-extract password from invite link
  const pwdMatch = e.target.value.match(/pwd=([\d,\w]+)/);
  if (pwdMatch) {
    document.getElementById('password').value = pwdMatch[1];
  }
});
```
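
For framework code without direct DOM access, a pure function is easier to reuse and test. A minimal sketch that swaps the password regex for the standard `URL` API; `parseInvite` is a hypothetical name, and it assumes the meeting number appears in the link's path.

```javascript
// Hypothetical helper: accepts an invite link or a bare meeting number
function parseInvite(input) {
  const text = input.trim();
  let url;
  try {
    url = new URL(text);
  } catch {
    // Not a URL: treat it as a meeting number with optional separators
    const digits = text.replace(/\D/g, '');
    return { meetingNumber: /^\d{9,11}$/.test(digits) ? digits : null, password: null };
  }
  const match = url.pathname.match(/\d{9,11}/); // Assumption: number is in the path
  return { meetingNumber: match ? match[0] : null, password: url.searchParams.get('pwd') };
}
```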

### Dynamic Language Switching

```javascript
// Change language at runtime
document.getElementById('language').addEventListener('change', (e) => {
  const lang = e.target.value;
  ZoomMtg.i18n.load(lang);
  ZoomMtg.i18n.reload(lang);
  ZoomMtg.reRender({ lang });
});
```

### Check System Requirements

```javascript
// Check browser compatibility before initializing
const requirements = ZoomMtg.checkSystemRequirements();
console.log('Browser info:', JSON.stringify(requirements));

if (!requirements.browserInfo.isChrome && !requirements.browserInfo.isFirefox) {
  alert('For best experience, use Chrome or Firefox');
}
```

## Sample Repositories

| Repository | Description |
|------------|-------------|
| [meetingsdk-web-sample](https://github.com/zoom/meetingsdk-web-sample) | Official samples (Client View & Component View) |
| [meetingsdk-react-sample](https://github.com/zoom/meetingsdk-react-sample) | React integration with TypeScript + Vite |
| [meetingsdk-web](https://github.com/zoom/meetingsdk-web) | SDK source with helper.html |
| [meetingsdk-auth-endpoint-sample](https://github.com/zoom/meetingsdk-auth-endpoint-sample) | Signature generation backend |

## Official Resources

- **Official docs**: https://developers.zoom.us/docs/meeting-sdk/web/
- **Client View API Reference**: https://marketplacefront.zoom.us/sdk/meeting/web/index.html
- **Component View API Reference**: https://marketplacefront.zoom.us/sdk/meeting/web/components/index.html
- **Developer forum**: https://devforum.zoom.us/

---

**Documentation Version**: Based on Zoom Web Meeting SDK v3.11+

**Need help?** Start with [SKILL.md](SKILL.md) for complete navigation.


# Zoom Meeting SDK (Web) - Documentation Index

Quick navigation guide for all Web SDK documentation.

## Start Here

| Document | Description |
|----------|-------------|
| **[SKILL.md](SKILL.md)** | Main entry point - Quick starts for both Client View and Component View |

## By View Type

### Client View (Full-Page)
| Document | Description |
|----------|-------------|
| **[client-view/SKILL.md](client-view/SKILL.md)** | Complete Client View reference |

### Component View (Embeddable)
| Document | Description |
|----------|-------------|
| **[component-view/SKILL.md](component-view/SKILL.md)** | Complete Component View reference |

## Concepts

| Document | Description |
|----------|-------------|
| **[concepts/sharedarraybuffer.md](concepts/sharedarraybuffer.md)** | HD video requirements, COOP/COEP headers |
| **[concepts/browser-support.md](concepts/browser-support.md)** | Feature matrix by browser |

## Examples

| Document | Description |
|----------|-------------|
| [examples/client-view-basic.md](examples/client-view-basic.md) | Basic Client View integration |
| [examples/component-view-react.md](examples/component-view-react.md) | React integration with Component View |

## Troubleshooting

| Document | Description |
|----------|-------------|
| **[troubleshooting/error-codes.md](troubleshooting/error-codes.md)** | All SDK error codes (3000-10000 range) |
| **[troubleshooting/common-issues.md](troubleshooting/common-issues.md)** | Quick diagnostics and fixes |

## By Topic

### Authentication
- [SKILL.md#authentication-endpoint-required](SKILL.md#authentication-endpoint-required) - Signature generation
- [SKILL.md#authorization-requirements-2026-update](SKILL.md#authorization-requirements-2026-update) - OBF tokens

### HD Video & Performance
- [concepts/sharedarraybuffer.md](concepts/sharedarraybuffer.md) - Enable 720p/1080p

### Events & Callbacks
- [SKILL.md#event-listeners-client-view](SKILL.md#event-listeners-client-view) - Client View events
- [SKILL.md#event-listeners-component-view](SKILL.md#event-listeners-component-view) - Component View events

### Government (ZFG)
- [SKILL.md#zoom-for-government-zfg](SKILL.md#zoom-for-government-zfg) - ZFG configuration

### China CDN
- [SKILL.md#china-cdn](SKILL.md#china-cdn) - China-specific CDN

## Quick Reference

### Client View vs Component View

| Aspect | Client View | Component View |
|--------|-------------|----------------|
| **Object** | `ZoomMtg` | `ZoomMtgEmbedded.createClient()` |
| **API Style** | Callbacks | Promises |
| **Password param** | `passWord` (capital W) | `password` (lowercase) |
| **Events** | `inMeetingServiceListener()` | `on()`/`off()` |

### Key Gotchas

1. **Password spelling differs between views!**
   - Client View: `passWord` (capital W)
   - Component View: `password` (lowercase)

2. **SharedArrayBuffer required for HD features**
   - 720p/1080p video
   - Gallery view (25 videos)
   - Virtual backgrounds

3. **March 2026 Authorization Change**
   - Apps joining external meetings need OBF or ZAK tokens

## External Resources

- **Official docs**: https://developers.zoom.us/docs/meeting-sdk/web/
- **Client View API**: https://marketplacefront.zoom.us/sdk/meeting/web/index.html
- **Component View API**: https://marketplacefront.zoom.us/sdk/meeting/web/components/index.html
- **GitHub samples**: https://github.com/zoom/meetingsdk-web-sample

## Operations

- [RUNBOOK.md](RUNBOOK.md) - 5-minute preflight and debugging checklist.
