# Meeting SDK Web Client View 5-Minute Preflight Runbook

Use this before deep debugging.

## Skill Doc Standard Note

- Skill entrypoint is `SKILL.md`.
- This runbook is an operational convention (recommended), not a required skill file.
- SDK/API names can drift between versions; validate them against the official docs or `raw-docs/` before release.

## 1) Confirm Integration Surface

- Confirm the integration embeds the Meeting SDK Web Client View rather than only opening a REST-issued `join_url`.
- Start with the default full UI; move to custom UI only after join/start is stable.
- Wrapper platforms (Web/React Native/Electron) require extra runtime and bridge checks.

## 2) Confirm Required Credentials

- Meeting SDK app credentials (Client ID/Secret).
- Backend-generated Meeting SDK signature/JWT.
- Meeting identifiers (`meetingNumber`, password) and ZAK for host start flows when needed.
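
A minimal backend sketch of how these credentials can combine into an HS256 signature. `buildSignature` is a hypothetical helper. It uses the claim names (`sdkKey`, `mn`, `role`, `iat`, `exp`, `tokenExp`), a 30-second backdate, and a two-hour lifetime.

```typescript
import { createHmac } from "node:crypto";

interface SignatureInput {
  clientId: string;
  clientSecret: string; // Backend only; never ship this to the browser.
  meetingNumber: string;
  role: 0 | 1; // 0 = participant, 1 = host.
  nowSec?: number; // Optional clock override for testing.
}

const toBase64Url = (value: object): string =>
  Buffer.from(JSON.stringify(value)).toString("base64url");

// Hypothetical helper: builds and signs an HS256 JWT.
function buildSignature(input: SignatureInput): string {
  const now = input.nowSec ?? Math.floor(Date.now() / 1000);
  const iat = now - 30; // 30 seconds ago.
  const exp = iat + 2 * 60 * 60; // Two-hour lifetime.

  const payload = {
    sdkKey: input.clientId,
    mn: input.meetingNumber,
    role: input.role,
    iat,
    exp,
    tokenExp: exp,
  };

  const header = { alg: "HS256", typ: "JWT" };
  const unsigned = `${toBase64Url(header)}.${toBase64Url(payload)}`;
  const mac = createHmac("sha256", input.clientSecret)
    .update(unsigned)
    .digest("base64url");
  return `${unsigned}.${mac}`;
}
```

Only the resulting token should reach the browser; the Client Secret stays on the server.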

## 3) Confirm Lifecycle Order

1. Initialize the SDK and register event handlers.
2. Authenticate: obtain the backend-generated signature/JWT for this session.
3. Join or start the meeting/webinar with role-appropriate credentials.
4. Handle in-meeting events and network/media state updates.
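
The steps above can be sketched as a callback chain in which each step runs only after the previous one succeeds. `ClientViewSdk` is an assumed, reduced shape of the Client View object; the method, option, and event names (`init`, `join`, `inMeetingServiceListener`, `leaveUrl`, `passWord`, `zak`, `onMeetingStatus`) should be validated for your version, which may expect extra fields. `runLifecycle` and `requestSignature` are hypothetical.

```typescript
type Callback = (data?: unknown) => void;

interface JoinInfo {
  meetingNumber: string;
  passWord: string; // Assumption: Client View field casing.
  userName: string;
  zak?: string; // Host start flows and authenticated joins.
}

// Assumption: reduced shape of the Client View SDK object.
interface ClientViewSdk {
  init(opts: { leaveUrl: string; success: Callback; error: Callback }): void;
  inMeetingServiceListener(event: string, handler: Callback): void;
  join(
    opts: JoinInfo & { signature: string; success: Callback; error: Callback },
  ): void;
}

interface Hooks {
  // Hypothetical call to your backend signature endpoint.
  requestSignature(ok: (signature: string) => void, fail: Callback): void;
  onStatus: Callback;
  onJoined: Callback;
  onError: Callback;
}

// Hypothetical helper: enforces init -> listeners -> signature -> join.
function runLifecycle(
  sdk: ClientViewSdk,
  leaveUrl: string,
  info: JoinInfo,
  hooks: Hooks,
): void {
  sdk.init({
    leaveUrl,
    error: hooks.onError,
    success: () => {
      // Register before join so early status events are not missed.
      sdk.inMeetingServiceListener("onMeetingStatus", hooks.onStatus);
      hooks.requestSignature((signature) => {
        sdk.join({
          ...info,
          signature,
          success: hooks.onJoined,
          error: hooks.onError,
        });
      }, hooks.onError);
    },
  });
}
```

Passing the SDK in as a parameter makes the ordering testable with a fake object.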

## 4) Confirm Event/State Handling

- Correlate meeting/session state changes with participant identity and role.
- Handle reconnect/waiting-room transitions explicitly.
- Keep callback/promise/event handlers idempotent to avoid duplicate actions.
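
One way to cover all three checks is a small per-participant state tracker that drops repeated events and rejects unexpected transitions. The state names, the transition table, and `SessionTracker` are hypothetical app-level constructs, not SDK values; map real SDK events onto them yourself.

```typescript
// Hypothetical app-level states; not SDK enum values.
type SessionState =
  | "connecting"
  | "waitingRoom"
  | "inMeeting"
  | "reconnecting"
  | "left";

interface Participant {
  userId: number;
  role: "host" | "attendee";
}

// Assumption: transitions this app treats as valid.
const ALLOWED: Record<SessionState, SessionState[]> = {
  connecting: ["waitingRoom", "inMeeting", "left"],
  waitingRoom: ["inMeeting", "reconnecting", "left"],
  inMeeting: ["waitingRoom", "reconnecting", "left"],
  reconnecting: ["inMeeting", "waitingRoom", "left"],
  left: ["connecting"],
};

type ChangeHandler = (who: Participant, next: SessionState) => void;

class SessionTracker {
  private states = new Map<number, SessionState>();
  private onChange: ChangeHandler;

  constructor(onChange: ChangeHandler) {
    this.onChange = onChange;
  }

  // Returns true only when the event caused a real state change.
  apply(who: Participant, next: SessionState): boolean {
    const prev = this.states.get(who.userId);
    if (prev === next) return false; // Duplicate event: no side effects.
    // The first event seen for a participant is accepted as-is.
    if (prev !== undefined && !ALLOWED[prev].includes(next)) return false;
    this.states.set(who.userId, next);
    this.onChange(who, next);
    return true;
  }
}
```

Keeping side effects inside `onChange` means a callback that fires twice triggers them once.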

## 5) Confirm Cleanup + Upgrade Posture

- Leave the meeting and release SDK resources cleanly.
- Remove listeners/subscriptions during component/app teardown.
- Re-check the quarterly version enforcement windows before releasing an update.
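
A minimal teardown sketch for the two cleanup checks, assuming each resource registers its own cleanup step. `Teardown` is a hypothetical helper. `guard` covers the case where a listener cannot be unregistered by muting it instead.

```typescript
// Hypothetical helper: collects cleanup steps and runs each at most once.
class Teardown {
  private steps: Array<() => void> = [];
  private closed = false;

  // Register a cleanup step, e.g. leaving the meeting or removing a listener.
  add(step: () => void): void {
    this.steps.push(step);
  }

  // Wrap a handler so it becomes a no-op once teardown has started.
  guard<T>(handler: (data: T) => void): (data: T) => void {
    return (data: T) => {
      if (!this.closed) handler(data);
    };
  }

  // Run steps in reverse order; one failure does not block the rest.
  run(): unknown[] {
    this.closed = true;
    const errors: unknown[] = [];
    for (let step = this.steps.pop(); step; step = this.steps.pop()) {
      try {
        step();
      } catch (err) {
        errors.push(err);
      }
    }
    return errors;
  }
}
```

Because `run()` drains its list, calling it from both an unmount hook and a page-exit handler does not repeat any step.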

## 6) Quick Probes

- Init/auth succeeds before join/start attempt.
- Join/start flow completes once on target platform without stale state.
- Core media controls (audio/video/share) respond to expected events.
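
These probes can be partly automated by recording a trace during a manual test run and checking it afterward. The event labels and `failedProbes` are hypothetical; the sketch assumes your own handlers append a label at each step.

```typescript
// Hypothetical labels pushed by your own handlers; not SDK event names.
type ProbeEvent =
  | "init:ok"
  | "auth:ok"
  | "join:attempt"
  | "join:ok"
  | "audio:changed"
  | "video:changed"
  | "share:changed";

// Returns one message per failed probe; an empty array means all passed.
function failedProbes(trace: ProbeEvent[]): string[] {
  const failures: string[] = [];
  const attempt = trace.indexOf("join:attempt");

  // Probe 1: init and auth both appear, and before the first join attempt.
  for (const step of ["init:ok", "auth:ok"] as const) {
    const at = trace.indexOf(step);
    if (at === -1 || (attempt !== -1 && at > attempt)) {
      failures.push(`${step} must precede join:attempt`);
    }
  }

  // Probe 2: join completes exactly once.
  const joins = trace.filter((e) => e === "join:ok").length;
  if (joins !== 1) failures.push(`expected 1 join:ok, saw ${joins}`);

  // Probe 3: each media control produced at least one event.
  for (const media of ["audio:changed", "video:changed", "share:changed"] as const) {
    if (!trace.includes(media)) failures.push(`missing ${media}`);
  }
  return failures;
}
```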

## 7) Fast Decision Tree

- 401/signature errors -> check backend signature claims, clock skew, and app credential mismatch.
- UI loads but cannot join -> check role, ZAK, the password field name, and meeting data.
- Duplicate or missing event callbacks -> listeners attached multiple times or detached too early.
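
For the first two branches, decoding the signature payload and comparing it with the join inputs can narrow the cause. `diagnoseSignature` is a hypothetical helper that checks the claims (`sdkKey`, `mn`, `role`, `iat`, `exp`). It reads claims only and does not verify the signature, so a wrong Client Secret will not show up here.

```typescript
interface Expected {
  clientId: string;
  meetingNumber: string;
  role: 0 | 1; // 0 = participant, 1 = host.
  hasZak: boolean;
  nowSec: number;
}

// Hypothetical helper: inspects JWT claims without verifying the signature.
function diagnoseSignature(jwt: string, want: Expected): string[] {
  const parts = jwt.split(".");
  if (parts.length !== 3) return ["not a three-part JWT"];

  // Convert base64url to base64 for atob; assumes ASCII claim values.
  const base64 = parts[1].replace(/-/g, "+").replace(/_/g, "/");
  const claims = JSON.parse(atob(base64));

  const issues: string[] = [];
  if (claims.sdkKey !== want.clientId) issues.push("app credential mismatch");
  if (String(claims.mn) !== want.meetingNumber) issues.push("meeting number mismatch");
  if (Number(claims.role) !== want.role) issues.push("role mismatch");
  if (claims.iat > want.nowSec) issues.push("iat in the future (clock skew)");
  if (claims.exp <= want.nowSec) issues.push("signature expired");
  if (want.role === 1 && !want.hasZak) issues.push("host start without ZAK");
  return issues;
}
```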

## 8) Source Checkpoints

### Official docs

- https://developers.zoom.us/docs/meeting-sdk/web/
- https://marketplacefront.zoom.us/sdk/meeting/web/index.html

### Raw docs in repo

- `raw-docs/developers.zoom.us/docs/meeting-sdk/web/client-view/`
- `raw-docs/marketplacefront.zoom.us/sdk/meeting-sdk/web/client-view/`
