---
name: zoom-meeting-sdk-web-client-view
description: |
  Zoom Meeting SDK Web - Client View. Full-page Zoom meeting experience with the familiar Zoom interface.
  Uses ZoomMtg global singleton with callback-based API. Ideal for quick integration with minimal
  customization. Provides the same UI as Zoom Web Client.
user-invocable: false
triggers:
  - "meeting sdk client view"
  - "zoommtg"
  - "full page zoom ui"
  - "password"
  - "preparewebsdk"
---

# Zoom Meeting SDK Web - Client View

Full-page Zoom meeting experience embedded in your web application. Client View provides the familiar Zoom interface with minimal customization needed.

## Overview

Client View uses the `ZoomMtg` global singleton to render a full-page meeting experience identical to the Zoom Web Client.

| Aspect | Details |
|--------|---------|
| **API Object** | `ZoomMtg` (global singleton) |
| **API Style** | Callback-based |
| **UI** | Full-page takeover |
| **Password param** | `passWord` (capital W) |
| **Events** | `inMeetingServiceListener()` |
| **Best For** | Quick integration, standard Zoom UI |

## Installation

### NPM

```bash
npm install @zoom/meetingsdk --save
```

```javascript
import { ZoomMtg } from '@zoom/meetingsdk';
```

### CDN

Replace `{VERSION}` with the SDK version you are targeting, and use the same version in every tag.

```html
<script src="https://source.zoom.us/{VERSION}/lib/vendor/react.min.js"></script>
<script src="https://source.zoom.us/{VERSION}/lib/vendor/react-dom.min.js"></script>
<script src="https://source.zoom.us/{VERSION}/lib/vendor/redux.min.js"></script>
<script src="https://source.zoom.us/{VERSION}/lib/vendor/redux-thunk.min.js"></script>
<script src="https://source.zoom.us/{VERSION}/lib/vendor/lodash.min.js"></script>
<script src="https://source.zoom.us/zoom-meeting-{VERSION}.min.js"></script>
```

## Complete Initialization Flow

```javascript
// Step 1: Check browser compatibility
console.log('Requirements:', ZoomMtg.checkSystemRequirements());

// Step 2: Set CDN path (optional - for China or custom hosting)
// ZoomMtg.setZoomJSLib('https://source.zoom.us/{VERSION}/lib', '/av');

// Step 3: Preload WebAssembly modules
ZoomMtg.preLoadWasm();
ZoomMtg.prepareWebSDK();

// Step 4: Load language resources
ZoomMtg.i18n.load('en-US');
ZoomMtg.i18n.onLoad(() => {
  
  // Step 5: Initialize SDK
  ZoomMtg.init({
    leaveUrl: '/meeting-ended',
    patchJsMedia: true,
    disableCORP: !window.crossOriginIsolated,
    success: () => {
      console.log('SDK initialized');
      
      // Step 6: Join meeting
      // signature comes from your backend; define the other values in your app first
      const joinPayload = {
        signature: signature,
        meetingNumber: meetingNumber,
        userName: userName,
        passWord: passWord,
        success: (res) => {
          console.log('Joined meeting');

          // Step 7: Post-join operations
          ZoomMtg.getAttendeeslist({});
          ZoomMtg.getCurrentUser({
            success: (res) => console.log('Current user:', res.result.currentUser)
          });
        },
        error: (err) => console.error('Join failed:', err)
      };

      // IMPORTANT: only include optional fields when they have real values
      // Passing undefined for some optional fields can cause runtime join errors
      if (userEmail) joinPayload.userEmail = userEmail;
      if (tk) joinPayload.tk = tk;
      if (zak) joinPayload.zak = zak;

      ZoomMtg.join(joinPayload);
    },
    error: (err) => console.error('Init failed:', err)
  });
});
```
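
The nested callbacks in this flow can be flattened with Promises. A minimal sketch; `callSdk` and `startMeeting` are hypothetical helpers, not SDK methods.

```javascript
// Hypothetical helper: adapts a { success, error } style method to a Promise.
function callSdk(sdk, method, params = {}) {
  return new Promise((resolve, reject) => {
    // Call through the object so the method keeps its `this` binding.
    sdk[method]({ ...params, success: resolve, error: reject });
  });
}

// Hypothetical helper: runs steps 3 to 6 in order and resolves with the join result.
async function startMeeting(sdk, initOptions, joinOptions, lang = 'en-US') {
  sdk.preLoadWasm();
  sdk.prepareWebSDK();

  // Wait for language resources before initializing.
  await new Promise((resolve) => {
    sdk.i18n.load(lang);
    sdk.i18n.onLoad(resolve);
  });

  await callSdk(sdk, 'init', initOptions);
  return callSdk(sdk, 'join', joinOptions);
}
```

Call it as `await startMeeting(ZoomMtg, { leaveUrl: '/meeting-ended' }, joinPayload)` inside a `try/catch`, so init and join failures land in one place.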

## ZoomMtg.init() - All Options

### Required

| Parameter | Type | Description |
|-----------|------|-------------|
| `leaveUrl` | `string` | URL to redirect to after leaving the meeting |

### UI Customization

| Parameter | Type | Default | Description |
|-----------|------|---------|-------------|
| `showMeetingHeader` | `boolean` | `true` | Show meeting number and topic |
| `disableInvite` | `boolean` | `false` | Hide invite button |
| `disableCallOut` | `boolean` | `false` | Hide call out option |
| `disableRecord` | `boolean` | `false` | Hide record button |
| `disableJoinAudio` | `boolean` | `false` | Hide join audio option |
| `disablePreview` | `boolean` | `false` | Skip audio/video preview |
| `audioPanelAlwaysOpen` | `boolean` | `false` | Keep audio panel open |
| `showPureSharingContent` | `boolean` | `false` | Prevent overlays on shared content |
| `videoHeader` | `boolean` | `true` | Show video tile header |
| `isLockBottom` | `boolean` | `true` | Show/hide footer |
| `videoDrag` | `boolean` | `true` | Enable dragging video tiles |
| `sharingMode` | `string` | `'both'` | `'both'` or `'fit'` |
| `screenShare` | `boolean` | `true` | Enable browser URL sharing |
| `hideShareAudioOption` | `boolean` | `false` | Hide "Share tab audio" checkbox |
| `disablePictureInPicture` | `boolean` | `false` | Disable PiP mode |
| `disableZoomLogo` | `boolean` | `false` | Remove Zoom logo (deprecated) |
| `defaultView` | `string` | `'speaker'` | `'gallery'`, `'speaker'`, `'multiSpeaker'` |

### Feature Toggles

| Parameter | Type | Default | Description |
|-----------|------|---------|-------------|
| `isSupportAV` | `boolean` | `true` | Enable audio/video |
| `isSupportChat` | `boolean` | `true` | Enable in-meeting chat |
| `isSupportQA` | `boolean` | `true` | Enable webinar Q&A |
| `isSupportCC` | `boolean` | `true` | Enable closed captions |
| `isSupportPolling` | `boolean` | `true` | Enable polling |
| `isSupportBreakout` | `boolean` | `true` | Enable breakout rooms |
| `isSupportNonverbal` | `boolean` | `true` | Enable nonverbal feedback |
| `isSupportSimulive` | `boolean` | `false` | Enable Simulive |
| `disableVoIP` | `boolean` | `false` | Disable VoIP |
| `disableReport` | `boolean` | `false` | Disable report feature |

### Video Quality

| Parameter | Type | Default | Description |
|-----------|------|---------|-------------|
| `enableHD` | `boolean` | `true` (≥2.8.0) | Enable 720p video |
| `enableFullHD` | `boolean` | `false` | Enable 1080p for webinar attendees |

### Advanced

| Parameter | Type | Default | Description |
|-----------|------|---------|-------------|
| `debug` | `boolean` | `false` | Enable debug logging |
| `patchJsMedia` | `boolean` | `false` | Auto-apply media fixes |
| `disableCORP` | `boolean` | `false` | Disable web isolation |
| `helper` | `string` | `''` | Path to helper.html |
| `externalLinkPage` | `string` | - | Page for external links |
| `webEndpoint` | `string` | - | Endpoint for Zoom for Government (ZFG) environments |
| `leaveOnPageUnload` | `boolean` | `false` | Clean up automatically when the page closes |
| `isShowJoiningErrorDialog` | `boolean` | `true` | Show error dialog on join failure |
| `meetingInfo` | `Array<string>` | `[...]` | Meeting info to display |
| `inviteUrlFormat` | `string` | `''` | Custom invite URL format |
| `loginWindow` | `object` | `{width: 400, height: 380}` | Login popup size |

### Callbacks

| Parameter | Type | Description |
|-----------|------|-------------|
| `success` | `Function` | Called on successful init |
| `error` | `Function` | Called on init failure |
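
These options can be combined into a reusable preset. A minimal sketch for a stripped-down attendee UI; `buildInitOptions` is a hypothetical helper, and the preset values are illustrative choices rather than SDK defaults.

```javascript
// Hypothetical helper; the preset below is an example, not the SDK's defaults.
function buildInitOptions({ leaveUrl, crossOriginIsolated, overrides = {} }) {
  // leaveUrl is the only required init() option, so fail early without it.
  if (!leaveUrl) throw new Error('leaveUrl is required');

  return {
    leaveUrl,
    patchJsMedia: true,
    disableCORP: !crossOriginIsolated,
    // Hide controls a plain attendee may not need.
    disableInvite: true,
    disableCallOut: true,
    disableRecord: true,
    // Caller-supplied values (including success/error) win over the preset.
    ...overrides,
  };
}
```

In the browser, pass `crossOriginIsolated: window.crossOriginIsolated` and hand the result to `ZoomMtg.init()`.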

## ZoomMtg.join() - All Options

### Required

| Parameter | Type | Description |
|-----------|------|-------------|
| `signature` | `string` | SDK JWT from backend (v5.0+: must include appKey prefix) |
| `meetingNumber` | `string \| number` | Meeting or webinar number |
| `userName` | `string` | Display name |
| `passWord` | `string` | Meeting password (capital W!) |

### Authentication

| Parameter | Type | When Required | Description |
|-----------|------|---------------|-------------|
| `zak` | `string` | Starting as host | Host's Zoom Access Key |
| `tk` | `string` | Registration required | Registrant token |
| `userEmail` | `string` | Webinars | User email |
| `obfToken` | `string` | March 2026+ | App Privilege Token |
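
The "When Required" column can be checked before calling `join()`. A minimal sketch; `missingAuthFields` and its scenario flags (`asHost`, `registrationRequired`, `isWebinar`) are hypothetical names, and `obfToken` is left out because the table gives only a date for it.

```javascript
// Hypothetical helper: lists auth fields the scenario needs but the payload lacks.
// The three flags are illustrative names supplied by your app, not SDK parameters.
function missingAuthFields(
  { asHost = false, registrationRequired = false, isWebinar = false },
  payload
) {
  const required = [];
  if (asHost) required.push('zak');
  if (registrationRequired) required.push('tk');
  if (isWebinar) required.push('userEmail');

  // Treat undefined and empty strings as missing.
  return required.filter((key) => !payload[key]);
}

const missing = missingAuthFields({ asHost: true, isWebinar: true }, { zak: 'host-zak' });
console.log(missing.join(', ')); // prints "userEmail"
```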

### Optional

| Parameter | Type | Description |
|-----------|------|-------------|
| `customerKey` | `string` | Custom ID (max 36 chars) |
| `recordingToken` | `string` | Local recording permission |

### Callbacks

| Parameter | Type | Description |
|-----------|------|-------------|
| `success` | `Function` | Called on successful join |
| `error` | `Function` | Called on join failure |

## Event Listeners

### User Events

```javascript
ZoomMtg.inMeetingServiceListener('onUserJoin', (data) => {
  console.log('User joined:', data);
  // { userId, userName, ... }
});

ZoomMtg.inMeetingServiceListener('onUserLeave', (data) => {
  console.log('User left:', data);
  // Reason codes:
  // 0: OTHER
  // 1: HOST_ENDED_MEETING
  // 2: SELF_LEAVE_FROM_IN_MEETING
  // 3: SELF_LEAVE_FROM_WAITING_ROOM
  // 4: SELF_LEAVE_FROM_WAITING_FOR_HOST_START
  // 5: MEETING_TRANSFER
  // 6: KICK_OUT_FROM_MEETING
  // 7: KICK_OUT_FROM_WAITING_ROOM
  // 8: LEAVE_FROM_DISCLAIMER
});

ZoomMtg.inMeetingServiceListener('onUserUpdate', (data) => {
  console.log('User updated:', data);
});

ZoomMtg.inMeetingServiceListener('onUserIsInWaitingRoom', (data) => {
  console.log('User in waiting room:', data);
});
```
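
The numeric leave codes are easier to act on once mapped to names. A minimal sketch, assuming the event payload carries the code in a field named `reasonCode` (log the payload to confirm for your SDK version); `watchLeaves` is a hypothetical helper.

```javascript
// Array index matches the reason code listed for onUserLeave.
const LEAVE_REASONS = [
  'OTHER',
  'HOST_ENDED_MEETING',
  'SELF_LEAVE_FROM_IN_MEETING',
  'SELF_LEAVE_FROM_WAITING_ROOM',
  'SELF_LEAVE_FROM_WAITING_FOR_HOST_START',
  'MEETING_TRANSFER',
  'KICK_OUT_FROM_MEETING',
  'KICK_OUT_FROM_WAITING_ROOM',
  'LEAVE_FROM_DISCLAIMER',
];

// Hypothetical helper: reports each leave with a readable reason.
function watchLeaves(sdk, onLeave) {
  sdk.inMeetingServiceListener('onUserLeave', (data) => {
    // Assumption: the code is exposed as data.reasonCode.
    const reason = LEAVE_REASONS[data.reasonCode] ?? 'UNKNOWN';
    onLeave({ reason, kickedOut: reason.startsWith('KICK_OUT') });
  });
}
```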

### Meeting Status

```javascript
ZoomMtg.inMeetingServiceListener('onMeetingStatus', (data) => {
  // status: 1=connecting, 2=connected, 3=disconnected, 4=reconnecting
  console.log('Status:', data.status);
});
```
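
Status `2` covers both the first connection and a recovery, so telling them apart needs a little state. A minimal sketch, assuming the payload exposes `status` with the four values listed; `watchConnection` and its handler names are hypothetical.

```javascript
const STATUS = { CONNECTING: 1, CONNECTED: 2, DISCONNECTED: 3, RECONNECTING: 4 };

// Hypothetical helper: turns raw status codes into app-level callbacks.
function watchConnection(sdk, { onConnected, onReconnecting, onRestored, onDisconnected }) {
  let recovering = false;

  sdk.inMeetingServiceListener('onMeetingStatus', (data) => {
    // Assumption: the code is exposed as data.status.
    if (data.status === STATUS.RECONNECTING) {
      recovering = true;
      onReconnecting();
    } else if (data.status === STATUS.CONNECTED) {
      // A connect that follows a reconnect attempt counts as a recovery.
      if (recovering) onRestored();
      else onConnected();
      recovering = false;
    } else if (data.status === STATUS.DISCONNECTED) {
      recovering = false;
      onDisconnected();
    }
  });
}
```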

### Audio/Video Events

```javascript
ZoomMtg.inMeetingServiceListener('onActiveSpeaker', (data) => {
  // [{userId, userName}]
  console.log('Active speaker:', data);
});

ZoomMtg.inMeetingServiceListener('onNetworkQualityChange', (data) => {
  // {level: 0-5, userId, type: 'uplink'}
  // 0-1=bad, 2=normal, 3-5=good
  console.log('Network quality:', data);
});

ZoomMtg.inMeetingServiceListener('onAudioQos', (data) => {
  console.log('Audio QoS:', data);
});

ZoomMtg.inMeetingServiceListener('onVideoQos', (data) => {
  console.log('Video QoS:', data);
});
```
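
The `level` bands for `onNetworkQualityChange` can drive a warning that fires only when a user's rating changes. A minimal sketch, assuming the `{level, userId}` payload shape shown in the comment; `rateNetwork` and `watchNetwork` are hypothetical helpers.

```javascript
// Hypothetical helper: 0-1 is bad, 2 is normal, 3-5 is good.
function rateNetwork(level) {
  if (level <= 1) return 'bad';
  if (level === 2) return 'normal';
  return 'good';
}

// Hypothetical helper: calls onChange only when a user's band changes.
function watchNetwork(sdk, onChange) {
  const lastRating = new Map();

  sdk.inMeetingServiceListener('onNetworkQualityChange', ({ level, userId }) => {
    const rating = rateNetwork(level);
    if (lastRating.get(userId) === rating) return; // same band, skip
    lastRating.set(userId, rating);
    onChange(userId, rating);
  });
}
```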

### Chat & Communication

```javascript
ZoomMtg.inMeetingServiceListener('onReceiveChatMsg', (data) => {
  console.log('Chat message:', data);
});

ZoomMtg.inMeetingServiceListener('onReceiveTranscriptionMsg', (data) => {
  console.log('Transcription:', data);
});

ZoomMtg.inMeetingServiceListener('onReceiveTranslateMsg', (data) => {
  console.log('Translation:', data);
});
```

### Recording & Sharing

```javascript
ZoomMtg.inMeetingServiceListener('onRecordingChange', (data) => {
  console.log('Recording status:', data);
});

ZoomMtg.inMeetingServiceListener('onShareContentChange', (data) => {
  console.log('Share content:', data);
});

ZoomMtg.inMeetingServiceListener('receiveSharingChannelReady', (data) => {
  console.log('Sharing channel ready:', data);
});
```

### Breakout Rooms

```javascript
ZoomMtg.inMeetingServiceListener('onRoomStatusChange', (data) => {
  // status: 2=InProgress, 3=Closing, 4=Closed
  console.log('Breakout room status:', data);
});
```

### Other Events

```javascript
ZoomMtg.inMeetingServiceListener('onJoinSpeed', (data) => {
  console.log('Join metrics:', data);
});

ZoomMtg.inMeetingServiceListener('onVbStatusChange', (data) => {
  console.log('Virtual background status:', data);
});

ZoomMtg.inMeetingServiceListener('onFocusModeStatusChange', (data) => {
  console.log('Focus mode:', data);
});

ZoomMtg.inMeetingServiceListener('onPictureInPicture', (data) => {
  console.log('PiP status:', data);
});

ZoomMtg.inMeetingServiceListener('onClaimStatus', (data) => {
  console.log('Host claim status:', data);
});
```

## Common Methods

### Meeting Info

```javascript
// Get current user
ZoomMtg.getCurrentUser({
  success: (res) => console.log(res.result.currentUser)
});

// Get all attendees
ZoomMtg.getAttendeeslist({});

// Get meeting info
ZoomMtg.getCurrentMeetingInfo({
  success: (res) => console.log(res)
});

// Get SDK version
ZoomMtg.getWebSDKVersion({
  success: (version) => console.log(version)
});
```

### Audio/Video Control

```javascript
// Mute/unmute specific user
ZoomMtg.mute({ userId, mute: true });

// Mute/unmute all
ZoomMtg.muteAll({ muteAll: true });

// Stop incoming audio
ZoomMtg.stopIncomingAudio({ stop: true });

// Mirror video
ZoomMtg.mirrorVideo({ mirror: true });
```

### Chat

```javascript
// Send chat message
ZoomMtg.sendChat({
  message: 'Hello!',
  userId: 0  // 0 = everyone
});
```

### Meeting Control

```javascript
// Leave meeting
ZoomMtg.leaveMeeting({});

// End meeting (host only)
ZoomMtg.endMeeting({});

// Lock meeting
ZoomMtg.lockMeeting({ lock: true });
```

### Host Controls

```javascript
// Make host
ZoomMtg.makeHost({ userId });

// Make co-host
ZoomMtg.makeCoHost({ userId });

// Remove co-host
ZoomMtg.withdrawCoHost({ userId });

// Remove participant
ZoomMtg.expel({ userId });

// Put on hold
ZoomMtg.putOnHold({ userId, bHold: true });

// Claim host with host key
ZoomMtg.claimHostWithHostKey({ hostKey: '123456' });

// Reclaim host
ZoomMtg.reclaimHost({});

// Admit all from waiting room
ZoomMtg.admitAll({});
```

### Raise Hand

```javascript
// Raise hand
ZoomMtg.raiseHand({ userId });

// Lower hand
ZoomMtg.lowerHand({ oderId });

// Lower all hands
ZoomMtg.lowerAllHands({});
```

### Spotlight & Pin

```javascript
// Spotlight video
ZoomMtg.operateSpotlight({ oderId, action: 'add' }); // or 'remove'

// Pin video
ZoomMtg.operatePin({ oderId, action: 'add' }); // or 'remove'

// Allow multi-pin
ZoomMtg.allowMultiPin({ allow: true });
```

### Screen Share

```javascript
// Start screen share
ZoomMtg.startScreenShare({});

// Share specific source (Electron)
ZoomMtg.shareSource({ source });
```

### Recording

```javascript
// Start/stop recording
ZoomMtg.record({ record: true }); // or false

// Show/hide record button
ZoomMtg.showRecordFunction({ show: true });
```

### Breakout Rooms

```javascript
// Create breakout room
ZoomMtg.createBreakoutRoom({
  rooms: [{ name: 'Room 1' }, { name: 'Room 2' }]
});

// Open breakout rooms
ZoomMtg.openBreakoutRooms({});

// Close breakout rooms
ZoomMtg.closeBreakoutRooms({});

// Join breakout room
ZoomMtg.joinBreakoutRoom({ roomId });

// Leave breakout room
ZoomMtg.leaveBreakoutRoom({});

// Move user to breakout room
ZoomMtg.moveUserToBreakoutRoom({ oderId, roomId });

// Get breakout room status
ZoomMtg.getBreakoutRoomStatus({
  success: (res) => console.log(res)
});
```

### Virtual Background

```javascript
// Check support
ZoomMtg.isSupportVirtualBackground({
  success: (data) => console.log(data.result.isSupport)
});

// Set virtual background
ZoomMtg.setVirtualBackground({ imageUrl: '...' });

// Get VB status
ZoomMtg.getVirtualBackgroundStatus({
  success: (data) => console.log(data)
});

// Lock virtual background (host)
ZoomMtg.lockVirtualBackground({ lock: true });
```
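
The support check and the setter can be chained so unsupported devices are skipped quietly. A minimal sketch; `applyVirtualBackground` is a hypothetical helper.

```javascript
// Hypothetical helper: resolves true if the setter was called, false if unsupported.
function applyVirtualBackground(sdk, imageUrl) {
  return new Promise((resolve) => {
    sdk.isSupportVirtualBackground({
      success: (data) => {
        if (!data.result.isSupport) {
          resolve(false); // skip the setter on unsupported devices
          return;
        }
        sdk.setVirtualBackground({ imageUrl });
        resolve(true);
      },
    });
  });
}
```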

### UI Control

```javascript
// Show/hide meeting header
ZoomMtg.showMeetingHeader({ show: true });

// Show/hide invite button
ZoomMtg.showInviteFunction({ show: true });

// Show/hide join audio button
ZoomMtg.showJoinAudioFunction({ show: true });

// Show/hide callout button
ZoomMtg.showCalloutFunction({ show: true });

// Re-render with new options
ZoomMtg.reRender({ lang: 'de-DE' });
```

### Language

```javascript
// Load language
ZoomMtg.i18n.load('de-DE');

// Reload language
ZoomMtg.i18n.reload('de-DE');

// Get current language
ZoomMtg.i18n.getCurrentLang();

// Get all translations
ZoomMtg.i18n.getAll();
```

## Rate Limits

| Method | Minimum interval between calls |
|--------|--------------------------------|
| `join()` | 10 seconds |
| `callOut()` | 10 seconds |
| `mute()` | 1 second |
| `muteAll()` | 5 seconds |
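
A client-side guard can keep repeated clicks from exceeding these limits. A minimal sketch, assuming each value is the shortest allowed gap between two calls to the same method; `createRateGuard` is a hypothetical helper that drops early calls rather than queueing them.

```javascript
// Assumption: each limit is a minimum gap between calls to that method.
const MIN_INTERVAL_MS = { join: 10000, callOut: 10000, mute: 1000, muteAll: 5000 };

// Hypothetical helper; `now` is injectable so the timing can be tested.
function createRateGuard(sdk, now = () => Date.now()) {
  const lastCall = new Map();

  // Returns true if the call was forwarded, false if it came too soon.
  return function call(method, params) {
    const interval = MIN_INTERVAL_MS[method] ?? 0;
    const current = now();
    const previous = lastCall.get(method);

    if (previous !== undefined && current - previous < interval) return false;

    lastCall.set(method, current);
    sdk[method](params);
    return true;
  };
}
```

With `const call = createRateGuard(ZoomMtg)`, a `false` result from `call('mute', { userId, mute: true })` is a cue to keep the button disabled a little longer.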

## DOM Elements

The SDK automatically adds these elements:

- `#zmmtg-root` - Main meeting container
- `#aria-notify-area` - Accessibility announcements

Do NOT manually create or remove these.

### SPA (React/Next) Overlay Gotcha

If the join succeeds but you see a blank/black area or your app shell instead of the meeting UI, the Zoom UI may be rendering **behind** your app layout. Ensure `#zmmtg-root` fills the viewport and sits above other fixed elements:

```css
#zmmtg-root {
  position: fixed !important;
  inset: 0 !important;
  z-index: 9999 !important;
}
```

### Join Payload Sanitization Gotcha

If `ZoomMtg.join()` only partially succeeds (the screen turns black and the console shows errors like `Cannot read properties of undefined (reading 'toString')`), sanitize the optional fields before calling `join()`.

Do not pass optional keys with `undefined` values (`userEmail`, `tk`, `zak`, etc.). Build a payload and only attach those keys when they are non-empty strings.
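
That rule can live in one place. A minimal sketch; `buildJoinPayload` is a hypothetical helper, and treating whitespace-only strings as empty is an added assumption.

```javascript
// Hypothetical helper: copies required fields, then adds only usable optional ones.
function buildJoinPayload(required, optional = {}) {
  const payload = { ...required };

  for (const [key, value] of Object.entries(optional)) {
    // Assumption: whitespace-only strings are as unusable as empty ones.
    if (typeof value === 'string' && value.trim() !== '') payload[key] = value;
  }
  return payload;
}

const payload = buildJoinPayload(
  { signature: 'jwt', meetingNumber: '123456789', userName: 'Ann', passWord: 'pw' },
  { userEmail: undefined, tk: '', zak: 'host-zak' }
);
console.log(Object.keys(payload).join(', '));
// prints "signature, meetingNumber, userName, passWord, zak"
```
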

Also prefer `defaultView: 'speaker'` in `ZoomMtg.init()` unless the SharedArrayBuffer prerequisites for gallery view are fully configured.
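
The view can also be picked at runtime. A minimal sketch, assuming cross-origin isolation plus an available `SharedArrayBuffer` is a good enough signal that gallery view will work; `pickDefaultView` is a hypothetical helper.

```javascript
// Hypothetical helper; `env` defaults to the global object (window in browsers).
function pickDefaultView(env = globalThis) {
  // Assumption: these two checks approximate the gallery-view prerequisites.
  const isolated = env.crossOriginIsolated === true;
  const hasSharedMemory = typeof env.SharedArrayBuffer === 'function';

  // Fall back to speaker view whenever either check fails.
  return isolated && hasSharedMemory ? 'gallery' : 'speaker';
}
```

Pass the result as `defaultView: pickDefaultView()` in the init options.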

## Resources

- [Main Web SDK Skill](../SKILL.md)
- [Reference Index](references/README.md)
- [Error Codes](../troubleshooting/error-codes.md)
- [Common Issues](../troubleshooting/common-issues.md)
- [SharedArrayBuffer Setup](../concepts/sharedarraybuffer.md)
- [Official API Reference](https://marketplacefront.zoom.us/sdk/meeting/web/index.html)

## Operations

- [RUNBOOK.md](RUNBOOK.md) - 5-minute preflight and debugging checklist.
