# Client View Reference Index

Use this index to find stable entry points for Client View behavior until the detailed per-method pages are expanded.

- [Client View Skill](../SKILL.md)
- [SharedArrayBuffer Setup](../../concepts/sharedarraybuffer.md)
- [Error Codes](../../troubleshooting/error-codes.md)
- [Common Issues](../../troubleshooting/common-issues.md)
- [Official API Reference](https://marketplacefront.zoom.us/sdk/meeting/web/index.html)
