# Meeting SDK Web Component View 5-Minute Preflight Runbook

Run these checks before deep debugging.

## Skill Doc Standard Note

- The skill entry point is `SKILL.md`.
- This runbook is an operational convention (recommended), not a required skill file.
- SDK/API names can change between versions; validate current names against the official docs or `raw-docs/` before release.

## 1) Confirm Integration Surface

- Confirm the integration embeds the Meeting SDK through Web Component View, rather than only using a REST `join_url`.
- Start with the default/full UI; move to a custom UI only after join/start is stable.
- On wrapper platforms (Web/React Native/Electron), run extra runtime and bridge checks.

## 2) Confirm Required Credentials

- Meeting SDK app credentials (Client ID/Secret).
- Backend-generated Meeting SDK signature/JWT.
- Meeting identifiers (`meetingNumber`, password) and ZAK for host start flows when needed.
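
A minimal backend sketch of how these credentials could combine into the signature, using Node's built-in `crypto` for an HS256 JWT. It uses the claim names `sdkKey`, `mn`, `role`, `iat`, `exp`, and `tokenExp`, a 30-second backdate, and a two-hour lifetime; `createSignature` is a hypothetical helper.

```typescript
import { Buffer } from "node:buffer";
import { createHmac } from "node:crypto";

interface SignatureInput {
  clientId: string;
  clientSecret: string;
  meetingNumber: string;
  role: 0 | 1; // 0 = participant, 1 = host.
  nowSeconds?: number; // Injectable clock, in Unix seconds.
}

// Serialize a JWT segment as base64url-encoded JSON.
const encodeSegment = (value: object): string =>
  Buffer.from(JSON.stringify(value)).toString("base64url");

// Hypothetical helper: runs on the backend only, so the secret never reaches the browser.
function createSignature(input: SignatureInput): string {
  const now = input.nowSeconds ?? Math.floor(Date.now() / 1000);
  const iat = now - 30; // 30 seconds ago.
  const exp = iat + 2 * 60 * 60; // Two-hour lifetime.

  const header = encodeSegment({ alg: "HS256", typ: "JWT" });
  const payload = encodeSegment({
    sdkKey: input.clientId,
    mn: input.meetingNumber,
    role: input.role,
    iat,
    exp,
    tokenExp: exp,
  });

  // Sign "header.payload" with the Client Secret.
  const mac = createHmac("sha256", input.clientSecret)
    .update(`${header}.${payload}`)
    .digest("base64url");
  return `${header}.${payload}.${mac}`;
}
```

Return only the resulting token and the Client ID (as `sdkKey`) to the browser, and decide `role` on the server instead of trusting a client-supplied value.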

## 3) Confirm Lifecycle Order

1. Initialize SDK and register event handlers.
2. Authenticate SDK session/token.
3. Join or start meeting/webinar with role-appropriate credentials.
4. Handle in-meeting events and network/media state updates.
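
The order above can be sketched as one async function. `MeetingClient` is a hypothetical stand-in for the SDK client, covering the `init`, `on`, and `join` methods and the `connection-change` event. In this sketch, step 2 fetches the signature and `sdkKey` and passes them to `join`.

```typescript
// Option names mirror the Component View join call.
interface JoinOptions {
  signature: string;
  sdkKey: string;
  meetingNumber: string;
  password: string;
  userName: string;
  zak?: string;
}

// Hypothetical subset of the SDK client used by this sketch.
interface MeetingClient {
  init(options: { zoomAppRoot: object; language: string }): Promise<unknown>;
  on(event: string, handler: (payload: unknown) => void): void;
  join(options: JoinOptions): Promise<unknown>;
}

// Hypothetical helper that enforces the lifecycle order.
async function enterMeeting(
  client: MeetingClient,
  root: object, // The DOM element that hosts the meeting UI.
  meeting: Omit<JoinOptions, "signature" | "sdkKey">,
  fetchSignature: (meetingNumber: string) => Promise<{ signature: string; sdkKey: string }>,
  onConnectionChange: (payload: unknown) => void,
): Promise<void> {
  // Step 1: initialize, then attach handlers before any join event can fire.
  await client.init({ zoomAppRoot: root, language: "en-US" });
  client.on("connection-change", onConnectionChange);

  // Step 2: get the signature and sdkKey from the backend.
  const { signature, sdkKey } = await fetchSignature(meeting.meetingNumber);

  // Step 3: join; `meeting.zak` is set when needed, such as for host start flows.
  await client.join({ ...meeting, signature, sdkKey });

  // Step 4 continues in the handler registered in step 1.
}
```

Because each step is awaited, a rejected `init` or signature request stops the flow before `join` runs.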

## 4) Confirm Event/State Handling

- Correlate meeting/session state changes with participant identity and role.
- Handle reconnect and waiting-room transitions explicitly.
- Keep callback, promise, and event handlers idempotent so a repeated event does not trigger a duplicate action.
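
One way to satisfy all three checks is to track the last known state per participant and act only on real transitions. This is a sketch: `StateEvent`, its state and role names, and `createStateHandler` are hypothetical app-level names, not SDK payloads, so you would map SDK events onto them.

```typescript
// Hypothetical app-level event shape; map SDK payloads onto it.
interface StateEvent {
  userId: number;
  role: "host" | "participant";
  state: "waiting" | "joined" | "reconnecting" | "left";
}

type TransitionListener = (previous: StateEvent | undefined, next: StateEvent) => void;

// Hypothetical helper: the returned handler reports true only when it acted on the event.
function createStateHandler(onTransition: TransitionListener): (event: StateEvent) => boolean {
  const lastByUser = new Map<number, StateEvent>();

  return (event) => {
    const previous = lastByUser.get(event.userId);
    // Same state and role as last time: a repeat delivery, so ignore it.
    if (previous && previous.state === event.state && previous.role === event.role) {
      return false;
    }
    lastByUser.set(event.userId, event);
    onTransition(previous, event);
    return true;
  };
}
```

Passing `previous` lets the app treat `reconnecting -> joined` differently from `waiting -> joined`.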

## 5) Confirm Cleanup + Upgrade Posture

- Leave the meeting, then release SDK resources.
- Remove listeners and subscriptions during component/app teardown.
- Re-check the quarterly minimum-version enforcement windows before shipping an update.
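
The cleanup checks can be sketched as a wrapper that records every listener and tears down exactly once. `TeardownClient`, `createSession`, and `releaseClient` are hypothetical; `on`, `off`, and `leaveMeeting` are Component View client methods.

```typescript
type Handler = (payload: unknown) => void;

// Hypothetical subset of the SDK client.
interface TeardownClient {
  on(event: string, handler: Handler): void;
  off(event: string, handler: Handler): void;
  leaveMeeting(): Promise<unknown>;
}

// `releaseClient` is a hypothetical callback wrapping the SDK's resource-release call.
function createSession(client: TeardownClient, releaseClient: () => unknown) {
  const listeners: Array<[string, Handler]> = [];
  let pending: Promise<void> | undefined;

  async function runTeardown(): Promise<void> {
    // Detach handlers first so they cannot update an unmounted component.
    for (const [event, handler] of listeners.splice(0)) {
      client.off(event, handler);
    }
    try {
      await client.leaveMeeting();
    } finally {
      // Release resources even when leaving fails.
      await releaseClient();
    }
  }

  return {
    subscribe(event: string, handler: Handler): void {
      client.on(event, handler);
      listeners.push([event, handler]);
    },
    // Repeat calls share the first promise, so teardown runs once.
    teardown(): Promise<void> {
      pending ??= runTeardown();
      return pending;
    },
  };
}
```

Call `teardown()` from the component's unmount hook. If the UI must observe the final leave event, move the `off` loop into the `finally` block.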

## 6) Quick Probes

- Init/auth succeeds before any join/start attempt.
- The join/start flow completes exactly once on the target platform, with no stale state from an earlier session.
- Core media controls (audio/video/share) respond to the expected events.
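
Each probe depends on the one before it, so a small runner can execute them in order and stop at the first failure. `Probe` and `firstFailingProbe` are hypothetical names; the probe bodies are yours to supply.

```typescript
// Hypothetical probe shape: resolve true on success.
interface Probe {
  name: string;
  run: () => Promise<boolean>;
}

// Hypothetical helper: returns the first failing probe's name, or undefined if all pass.
async function firstFailingProbe(probes: Probe[]): Promise<string | undefined> {
  for (const probe of probes) {
    let passed = false;
    try {
      passed = await probe.run();
    } catch {
      // A thrown error counts as a failure; `passed` stays false.
    }
    if (!passed) {
      return probe.name; // Later probes are skipped.
    }
  }
  return undefined;
}
```

List the probes as init/auth, join/start, then media controls, so the returned name points at the earliest broken stage.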

## 7) Fast Decision Tree

- 401/signature errors -> wrong backend signature claims, clock skew, or mismatched app credentials.
- UI loads but join fails -> wrong role, ZAK, or password field, or invalid meeting data.
- Duplicate or missing events -> listeners attached multiple times or detached too early.
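
For the 401/signature branch, decoding the token payload is a quick way to separate claim mismatches from clock problems. This sketch checks the claims `sdkKey`, `mn`, `role`, `iat`, and `exp`; `diagnoseSignature` is a hypothetical helper, and it does not verify the token's cryptographic signature.

```typescript
import { Buffer } from "node:buffer";

interface ExpectedClaims {
  clientId: string;
  meetingNumber: string;
  role: number;
}

// Hypothetical helper: lists likely causes found in the decoded payload only.
function diagnoseSignature(token: string, expected: ExpectedClaims, nowSeconds: number): string[] {
  const parts = token.split(".");
  if (parts.length !== 3) return ["malformed token"];

  let parsed: unknown;
  try {
    parsed = JSON.parse(Buffer.from(parts[1], "base64url").toString("utf8"));
  } catch {
    return ["malformed token"];
  }
  if (typeof parsed !== "object" || parsed === null) return ["malformed token"];
  const claims = parsed as Record<string, unknown>;

  const problems: string[] = [];
  if (claims.sdkKey !== expected.clientId) problems.push("app credentials mismatch");
  if (String(claims.mn) !== expected.meetingNumber) problems.push("meeting number mismatch");
  if (Number(claims.role) !== expected.role) problems.push("role mismatch");
  if (typeof claims.iat !== "number" || claims.iat > nowSeconds) {
    problems.push("iat missing or in the future");
  }
  if (typeof claims.exp !== "number" || claims.exp <= nowSeconds) {
    problems.push("exp missing or expired");
  }
  return problems;
}
```

If the list is empty and the 401 persists, check next whether the backend signed with the wrong Client Secret.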

## 8) Source Checkpoints

### Official docs

- https://developers.zoom.us/docs/meeting-sdk/web/
- https://marketplacefront.zoom.us/sdk/meeting/web/components/index.html

### Raw docs in repo

- `raw-docs/developers.zoom.us/docs/meeting-sdk/web/component-view/`
- `raw-docs/marketplacefront.zoom.us/sdk/meeting-sdk/web/component-view/`
