---
name: zoom-meeting-sdk-web-component-view
description: |
  Zoom Meeting SDK Web - Component View. Embeddable Zoom meeting components with Promise-based API
  for flexible integration. Ideal for React/Vue/Angular apps and custom layouts. Uses ZoomMtgEmbedded
  with async/await patterns and embeddable UI containers.
user-invocable: false
triggers:
  - "meeting sdk component view"
  - "zoommtgembedded"
  - "zoomapproot"
  - "embeddable meeting ui"
  - "component view embedded zoom"
  - "custom meeting ui"
  - "custom zoom meeting ui"
  - "custom meeting video ui"
  - "custom video ui for meeting"
---

# Zoom Meeting SDK Web - Component View

Component View provides Zoom meeting components that you can embed in any web application, with a Promise-based API and a customizable UI.

This is the correct web skill for a **custom UI around a real Zoom meeting**.
Do not route to Video SDK unless the user is building a non-meeting custom session product.

## Overview

Component View uses `ZoomMtgEmbedded.createClient()` to create embeddable meeting components within a specific container element.

| Aspect | Details |
|--------|---------|
| **API Object** | `ZoomMtgEmbedded.createClient()` (instance) |
| **API Style** | Promise-based (async/await) |
| **UI** | Embeddable in any container |
| **Password param** | `password` (all lowercase; Client View uses `passWord`) |
| **Events** | `on()`/`off()` |
| **Best For** | Custom layouts, React/Vue/Angular apps |

## Installation

### NPM

```bash
npm install @zoom/meetingsdk --save
```

```javascript
import ZoomMtgEmbedded from '@zoom/meetingsdk/embedded';
```

### CDN

Replace `{VERSION}` with the SDK version you are targeting, and use the same value in every tag.

```html
<script src="https://source.zoom.us/{VERSION}/lib/vendor/react.min.js"></script>
<script src="https://source.zoom.us/{VERSION}/lib/vendor/react-dom.min.js"></script>
<script src="https://source.zoom.us/{VERSION}/lib/vendor/redux.min.js"></script>
<script src="https://source.zoom.us/{VERSION}/lib/vendor/redux-thunk.min.js"></script>
<script src="https://source.zoom.us/{VERSION}/lib/vendor/lodash.min.js"></script>
<script src="https://source.zoom.us/zoom-meeting-embedded-{VERSION}.min.js"></script>
```
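
If you would rather load these files on demand than hard-code the tags, a minimal sketch is to build the same URLs from one version string and append them one at a time. It assumes the vendor libraries must finish loading before the embedded bundle, as the tag order suggests. `zoomCdnUrls` and `loadZoomFromCdn` are hypothetical helpers, not SDK functions.

```javascript
// Hypothetical helper: returns the CDN URLs in the same order as the script tags.
function zoomCdnUrls(version) {
  const vendors = ['react', 'react-dom', 'redux', 'redux-thunk', 'lodash'];
  return [
    ...vendors.map((name) => `https://source.zoom.us/${version}/lib/vendor/${name}.min.js`),
    `https://source.zoom.us/zoom-meeting-embedded-${version}.min.js`,
  ];
}

// Hypothetical helper: appends each script only after the previous one has loaded.
// Assumption: load order matters, so scripts are loaded sequentially.
async function loadZoomFromCdn(version, doc = document) {
  for (const src of zoomCdnUrls(version)) {
    await new Promise((resolve, reject) => {
      const script = doc.createElement('script');
      script.src = src;
      script.onload = resolve;
      script.onerror = () => reject(new Error(`Failed to load ${src}`));
      doc.head.appendChild(script);
    });
  }
}
```

Deriving every URL from one argument keeps the vendor files and the SDK bundle on the same version.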

## Complete Initialization Flow

```javascript
import ZoomMtgEmbedded from '@zoom/meetingsdk/embedded';

// Step 1: Create client instance (do once, not on every render!)
const client = ZoomMtgEmbedded.createClient();

async function joinMeeting() {
  try {
    // Step 2: Get container element
    const meetingSDKElement = document.getElementById('meetingSDKElement');

    // Step 3: Initialize client
    await client.init({
      zoomAppRoot: meetingSDKElement,
      language: 'en-US',
      debug: true,
      patchJsMedia: true,
      leaveOnPageUnload: true,
    });

    // Step 4: Join meeting
    await client.join({
      signature: signature,
      sdkKey: sdkKey,
      meetingNumber: meetingNumber,
      userName: userName,
      password: password,  // lowercase!
      userEmail: userEmail,
    });

    console.log('Joined successfully!');
  } catch (error) {
    console.error('Failed to join:', error);
  }
}
```
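
One way to enforce the "create once" rule is to cache the client, so that repeated join attempts share it. `createMeetingSession` is a hypothetical helper.

```javascript
// Hypothetical helper: creates the client lazily and reuses it for every join attempt.
function createMeetingSession(createClient, initOptions) {
  let client = null;

  return {
    async join(joinOptions) {
      client ??= createClient();
      await client.init(initOptions);
      await client.join(joinOptions);
      return client;
    },
  };
}
```

For example, call `createMeetingSession(() => ZoomMtgEmbedded.createClient(), { zoomAppRoot: meetingSDKElement })` once and use `session.join(...)` from your button handler.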

## client.init() - All Options

### Required

| Parameter | Type | Description |
|-----------|------|-------------|
| `zoomAppRoot` | `HTMLElement` | Container element for meeting UI |

### Display

| Parameter | Type | Default | Description |
|-----------|------|---------|-------------|
| `language` | `string` | `'en-US'` | UI language |
| `debug` | `boolean` | `false` | Enable debug logging |

### Media

| Parameter | Type | Default | Description |
|-----------|------|---------|-------------|
| `patchJsMedia` | `boolean` | `false` | Automatically apply media library fixes |
| `leaveOnPageUnload` | `boolean` | `false` | Leave the meeting and clean up when the page unloads |
| `enableHD` | `boolean` | `true` | Enable 720p video |
| `enableFullHD` | `boolean` | `false` | Enable 1080p video |

### Customization

| Parameter | Type | Description |
|-----------|------|-------------|
| `customize` | `object` | UI customization options |
| `webEndpoint` | `string` | For Zoom for Government (ZFG): `'www.zoomgov.com'` |
| `assetPath` | `string` | Custom path for the audio/video (AV) libraries |
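
A small builder can combine these options and fail early when the container is missing. In this sketch, `buildInitOptions` and its `government` flag are hypothetical, and the baseline values are an assumed starting point copied from the initialization flow rather than the SDK defaults.

```javascript
// Hypothetical helper: assembles the object passed to client.init().
function buildInitOptions(zoomAppRoot, { government = false, ...overrides } = {}) {
  if (!zoomAppRoot) {
    throw new Error('zoomAppRoot is required: was the container rendered yet?');
  }

  // Assumed baseline values; any option passed by the caller overrides them.
  const options = {
    zoomAppRoot,
    language: 'en-US',
    patchJsMedia: true,
    leaveOnPageUnload: true,
    ...overrides,
  };

  // `government` is not an SDK option; it only selects the ZFG endpoint.
  if (government) {
    options.webEndpoint = 'www.zoomgov.com';
  }
  return options;
}
```

The null check matters because `document.getElementById()` returns `null` when it runs before the container exists.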

### Customize Object

```javascript
await client.init({
  zoomAppRoot: element,
  customize: {
    // Meeting info displayed
    meetingInfo: [
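      'topic',
      'host',
      'mn',          // meeting number
      'pwd',         // meeting password
      'telPwd',      // telephone (dial-in) password
      'invite',
      'participant',
      'dc',          // data center
      'enctype'      // encryption type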
    ],
    
    // Video customization
    video: {
      isResizable: true,
      viewSizes: {
        default: {
          width: 1000,
          height: 600
        },
        ribbon: {
          width: 300,
          height: 700
        }
      },
      popper: {
        disableDraggable: false
      }
    },
    
    // Custom toolbar buttons
    toolbar: {
      buttons: [
        {
          text: 'Custom Button',
          className: 'custom-btn',
          onClick: () => {
            console.log('Custom button clicked');
          }
        }
      ]
    },
    
    // Active speaker indicator
    activeSpaker: {
      strokeColor: '#00FF00'
    }
  }
});
```

## client.join() - All Options

### Required

| Parameter | Type | Description |
|-----------|------|-------------|
| `signature` | `string` | SDK JWT from backend |
| `sdkKey` | `string` | SDK Key / Client ID |
| `meetingNumber` | `string \| number` | Meeting number |
| `userName` | `string` | Display name |
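
The `signature` is produced on your backend so the SDK secret never reaches the browser. A minimal Node.js sketch follows, signing an HS256 JWT with the claims `sdkKey`, `mn`, `role`, `iat`, `exp` and `tokenExp` and a two-hour lifetime. `createMeetingSignature` is a hypothetical helper.

```javascript
// Server side only: never ship the SDK secret to the browser.
const { createHmac } = require('node:crypto');

function base64UrlJson(value) {
  return Buffer.from(JSON.stringify(value)).toString('base64url');
}

// Hypothetical helper: signs an HS256 JWT to pass as `signature` to client.join().
function createMeetingSignature({ sdkKey, sdkSecret, meetingNumber, role = 0, now = Date.now() }) {
  const iat = Math.floor(now / 1000) - 30; // backdate slightly to tolerate clock skew
  const exp = iat + 2 * 60 * 60;           // two-hour lifetime

  const header = base64UrlJson({ alg: 'HS256', typ: 'JWT' });
  // role 0 = participant, 1 = host.
  const payload = base64UrlJson({
    sdkKey,
    mn: String(meetingNumber),
    role,
    iat,
    exp,
    tokenExp: exp,
  });

  const signed = createHmac('sha256', sdkSecret)
    .update(`${header}.${payload}`)
    .digest('base64url');
  return `${header}.${payload}.${signed}`;
}
```

Decide `role` on the server from the authenticated user rather than trusting a value sent by the browser.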

### Authentication

| Parameter | Type | When Required | Description |
|-----------|------|---------------|-------------|
| `password` | `string` | If the meeting has one | Meeting password (parameter name is all lowercase) |
| `zak` | `string` | Starting as host | Host's Zoom Access Key (ZAK) token |
| `tk` | `string` | Meeting requires registration | Registrant token |
| `userEmail` | `string` | Webinars | User email |
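
The required and conditional parameters can be checked before calling `join()`, which turns a missing token into a readable local error. This is a sketch of the rules in the tables; `buildJoinOptions` and its `asHost`, `needsRegistration`, and `isWebinar` flags are hypothetical and stand for facts your app already knows about the meeting.

```javascript
// Hypothetical helper: validates and returns the object passed to client.join().
function buildJoinOptions(params, { asHost = false, needsRegistration = false, isWebinar = false } = {}) {
  const required = ['signature', 'sdkKey', 'meetingNumber', 'userName'];
  if (asHost) required.push('zak');
  if (needsRegistration) required.push('tk');
  if (isWebinar) required.push('userEmail');

  const missing = required.filter((key) => !params[key]);
  if (missing.length > 0) {
    throw new Error(`Missing join options: ${missing.join(', ')}`);
  }

  // Drop keys whose value is undefined so only supplied options are sent.
  return Object.fromEntries(
    Object.entries(params).filter(([, value]) => value !== undefined)
  );
}
```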

## Event Listeners

### Syntax

```javascript
// Subscribe
client.on('event-name', callback);

// Unsubscribe
client.off('event-name', callback);
```
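
Because `off()` takes the callback as an argument, it presumably needs the same function reference that was passed to `on()`. A minimal sketch under that assumption registers several handlers and returns one cleanup function; `subscribeAll` is a hypothetical helper.

```javascript
// Hypothetical helper: `handlers` maps event names to callbacks.
function subscribeAll(client, handlers) {
  const entries = Object.entries(handlers);
  for (const [event, callback] of entries) {
    client.on(event, callback);
  }

  // Assumption: off() matches by reference, so reuse the exact callbacks registered above.
  return function unsubscribeAll() {
    for (const [event, callback] of entries) {
      client.off(event, callback);
    }
  };
}
```

The returned function can be handed directly to a framework teardown hook, such as the return value of a React `useEffect`.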

### Connection Events

```javascript
client.on('connection-change', (payload) => {
  // payload.state: 'Connecting', 'Connected', 'Reconnecting', 'Closed'
  console.log('Connection state:', payload.state);
  
  if (payload.state === 'Closed') {
    console.log('Reason:', payload.reason);
  }
});
```
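
When later code must wait for a live connection, the event can be wrapped in a promise. This sketch relies only on the `state` and `reason` fields used in this section; `waitForConnected` and its 30-second default timeout are assumptions.

```javascript
// Hypothetical helper: resolves on 'Connected', rejects on 'Closed' or timeout.
function waitForConnected(client, timeoutMs = 30000) { // assumed default timeout
  return new Promise((resolve, reject) => {
    // Remove the timer and listener before settling, whichever path wins.
    const finish = (settle, value) => {
      clearTimeout(timer);
      client.off('connection-change', onChange);
      settle(value);
    };

    const onChange = (payload) => {
      if (payload.state === 'Connected') {
        finish(resolve, payload);
      } else if (payload.state === 'Closed') {
        finish(reject, new Error(`Connection closed: ${payload.reason}`));
      }
    };

    const timer = setTimeout(
      () => finish(reject, new Error('Timed out waiting for connection')),
      timeoutMs
    );
    client.on('connection-change', onChange);
  });
}
```

Subscribe before joining so the event is not missed, for example `await Promise.all([waitForConnected(client), client.join(options)])`.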

### User Events

```javascript
client.on('user-added', (payload) => {
  // Array of users who joined
  console.log('Users added:', payload);
  payload.forEach(user => {
    console.log('User ID:', user.oderId);
    console.log('Name:', user.displayName);
  });
});

client.on('user-removed', (payload) => {
  // Array of users who left
  console.log('Users removed:', payload);
});

client.on('user-updated', (payload) => {
  // Array of users whose properties changed
  console.log('Users updated:', payload);
});
```
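
Together, these three events are enough to maintain a local roster for a custom participant list. This sketch keys each user by `oderId`, the ID field read in the `user-added` example above, and merges `user-updated` entries into the stored user. `trackRoster` is a hypothetical helper.

```javascript
// Hypothetical helper: keeps a Map of oderId -> user in sync with the user events.
function trackRoster(client, onChange = () => {}) {
  const roster = new Map();
  const notify = () => onChange([...roster.values()]);

  client.on('user-added', (users) => {
    users.forEach((user) => roster.set(user.oderId, user));
    notify();
  });

  client.on('user-updated', (users) => {
    // Merge each update into the stored user.
    users.forEach((user) => roster.set(user.oderId, { ...roster.get(user.oderId), ...user }));
    notify();
  });

  client.on('user-removed', (users) => {
    users.forEach((user) => roster.delete(user.oderId));
    notify();
  });

  return roster;
}
```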

### Audio Events

```javascript
client.on('active-speaker', (payload) => {
  // Current active speaker
  console.log('Active speaker:', payload);
});

client.on('audio-statistic-data-change', (payload) => {
  console.log('Audio stats:', payload);
});
```

### Video Events

```javascript
client.on('video-active-change', (payload) => {
  // Video state changed
  console.log('Video active:', payload);
});

client.on('video-statistic-data-change', (payload) => {
  console.log('Video stats:', payload);
});
```

### Share Events

```javascript
client.on('active-share-change', (payload) => {
  console.log('Share status:', payload);
});

client.on('share-statistic-data-change', (payload) => {
  console.log('Share stats:', payload);
});
```

### Chat Events

```javascript
client.on('chat-on-message', (payload) => {
  console.log('Chat message:', payload);
});
```

### Recording Events

```javascript
client.on('recording-change', (payload) => {
  console.log('Recording status:', payload);
});
```

### Media Device Events

```javascript
client.on('media-sdk-change', (payload) => {
  console.log('Media SDK:', payload);
});

client.on('device-change', () => {
  console.log('Device changed');
});
```

## Common Methods

### User Information

```javascript
// Get current user
const currentUser = client.getCurrentUser();
console.log('Current user:', currentUser);

// Get all participants
const participants = client.getParticipantsList();
console.log('Participants:', participants);

// Check if user is host
const isHost = client.isHost();
```

### Audio Control

```javascript
// Mute/unmute self
await client.mute(true);  // mute
await client.mute(false); // unmute

// Mute/unmute specific user (host only)
await client.muteAudio(userId, true);

// Mute all (host only)
await client.muteAllAudio(true);
```

### Video Control

```javascript
// Start/stop video
await client.startVideo();
await client.stopVideo();

// Mute/unmute user's video (host only)
await client.muteVideo(userId, true);
```

### Meeting Control

```javascript
// Leave meeting
client.leaveMeeting();

// End meeting (host only)
client.endMeeting();
```
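
A single exit button can pick between the two calls by checking `isHost()` first. This is a minimal sketch; `exitMeeting` and its `endForAll` flag are hypothetical, and falling back to leaving for non-hosts is an assumed design choice.

```javascript
// Hypothetical helper: ends the meeting only when asked to and allowed to.
async function exitMeeting(client, { endForAll = false } = {}) {
  if (endForAll && client.isHost()) {
    await client.endMeeting();
    return 'ended';
  }

  // Assumed fallback: non-hosts, and hosts who did not ask to end, just leave.
  await client.leaveMeeting();
  return 'left';
}
```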

### Screen Share

```javascript
// Start screen share
await client.startShareScreen();

// Stop screen share
await client.stopShareScreen();
```

### Recording

```javascript
// Start recording (cloud)
await client.startCloudRecording();

// Stop recording
await client.stopCloudRecording();
```

### Virtual Background

```javascript
// Check support
const isSupported = await client.isSupportVirtualBackground();

// Set virtual background
await client.setVirtualBackground(imageUrl);

// Remove virtual background
await client.removeVirtualBackground();
```
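
The support check is most useful as a guard in front of the other two calls. A minimal sketch using only the methods listed here; `applyVirtualBackground` is a hypothetical helper, and treating an empty URL as "remove" is an assumed convention.

```javascript
// Hypothetical helper: returns false when virtual backgrounds are not supported.
async function applyVirtualBackground(client, imageUrl) {
  if (!(await client.isSupportVirtualBackground())) {
    return false;
  }

  if (imageUrl) {
    await client.setVirtualBackground(imageUrl);
  } else {
    // Assumed convention: no URL means clear the current background.
    await client.removeVirtualBackground();
  }
  return true;
}
```

A `false` result is a good signal to hide or disable the background picker in your UI.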

### Rename

```javascript
// Rename user
await client.rename(userId, 'New Name');
```

## React Integration

### Basic Pattern

```tsx
import { useEffect, useRef, useState, useCallback } from 'react';
import ZoomMtgEmbedded from '@zoom/meetingsdk/embedded';

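type ZoomClient = ReturnType<typeof ZoomMtgEmbedded.createClient>;

interface Props {
  meetingNumber: string;
  password: string;
  userName: string;
}

// Hypothetical backend route and response shape: replace with your own signature endpoint
async function fetchSignature(meetingNumber: string): Promise<{ signature: string; sdkKey: string }> {
  const response = await fetch('/api/zoom/signature', {
    method: 'POST',
    headers: { 'Content-Type': 'application/json' },
    body: JSON.stringify({ meetingNumber }),
  });
  if (!response.ok) throw new Error(`Signature request failed: ${response.status}`);
  return response.json();
}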

function ZoomMeeting({ meetingNumber, password, userName }: Props) {
  const clientRef = useRef<ZoomClient | null>(null);
  const containerRef = useRef<HTMLDivElement>(null);
  const [isJoined, setIsJoined] = useState(false);
  const [error, setError] = useState<string | null>(null);

  // Create client once
  useEffect(() => {
    if (!clientRef.current) {
      clientRef.current = ZoomMtgEmbedded.createClient();
    }
  }, []);

  const joinMeeting = useCallback(async () => {
    if (!clientRef.current || !containerRef.current) return;

    try {
      // Get signature from backend
      const { signature, sdkKey } = await fetchSignature(meetingNumber);
      
      await clientRef.current.init({
        zoomAppRoot: containerRef.current,
        language: 'en-US',
        patchJsMedia: true,
        leaveOnPageUnload: true,
      });

      await clientRef.current.join({
        signature,
        sdkKey,
        meetingNumber,
        password,
        userName,
      });

      setIsJoined(true);
    } catch (err) {
      setError(err instanceof Error ? err.message : 'Failed to join');
    }
  }, [meetingNumber, password, userName]);

  return (
    <div>
      <div 
        ref={containerRef} 
        style={{ width: '100%', height: '500px' }} 
      />
      {!isJoined && (
        <button onClick={joinMeeting}>Join Meeting</button>
      )}
      {error && <div className="error">{error}</div>}
    </div>
  );
}
```

### Event Handling in React

```tsx
useEffect(() => {
  if (!clientRef.current) return;
  
  const handleConnectionChange = (payload: any) => {
    if (payload.state === 'Connected') {
      setIsJoined(true);
    } else if (payload.state === 'Closed') {
      setIsJoined(false);
    }
  };

  const handleUserAdded = (payload: any) => {
    console.log('Users joined:', payload);
  };

  clientRef.current.on('connection-change', handleConnectionChange);
  clientRef.current.on('user-added', handleUserAdded);

  return () => {
    clientRef.current?.off('connection-change', handleConnectionChange);
    clientRef.current?.off('user-added', handleUserAdded);
  };
}, []);
```

## Positioning and Resizing

### Initial Size

```javascript
await client.init({
  zoomAppRoot: element,
  customize: {
    video: {
      viewSizes: {
        default: { width: 1000, height: 600 }
      }
    }
  }
});
```

### Dynamic Resizing

The container element size determines the meeting UI size. To resize:

```javascript
// Just resize the container
document.getElementById('meetingSDKElement').style.width = '1200px';
document.getElementById('meetingSDKElement').style.height = '800px';
```
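
For responsive layouts, the height can be derived from the available width instead of being hard-coded. This sketch assumes the meeting UI follows the container size as described here, and it borrows the 1000 x 600 ratio from the initial size example; `resizeMeeting` is a hypothetical helper.

```javascript
// Hypothetical helper: sets the container size while keeping a fixed aspect ratio.
// Assumed ratio: 1000 / 600, matching the initial view size.
function resizeMeeting(container, width, aspectRatio = 1000 / 600) {
  const height = Math.round(width / aspectRatio);
  container.style.width = `${width}px`;
  container.style.height = `${height}px`;
  return { width, height };
}
```

Call it from a `resize` listener with the parent's width, for example `resizeMeeting(container, container.parentElement.clientWidth)`.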

### Making it Resizable

```javascript
await client.init({
  zoomAppRoot: element,
  customize: {
    video: {
      isResizable: true
    }
  }
});
```

## Supported Features

Component View supports core meeting functionality. Some features from Client View may not be available.

| Feature | Supported |
|---------|-----------|
| Audio/Video | ✅ |
| Screen Share | ✅ |
| Chat | ✅ |
| Virtual Background | ✅ |
| Breakout Rooms | ✅ |
| Cloud Recording | ✅ |
| Closed Captions | ✅ |
| Live Transcription | ✅ |
| Waiting Room | ✅ |
| Gallery View | ✅ |
| Reactions | ✅ |
| Raise Hand | ✅ |

Contact Zoom Developer Support to request additional features.

## Error Handling

```javascript
try {
  await client.join({
    // ... options
  });
} catch (error) {
  // error.reason contains error code
  // error.message contains description
  
  switch (error.reason) {
    case 'WRONG_MEETING_PASSWORD':
      console.error('Incorrect password');
      break;
    case 'MEETING_NOT_START':
      console.error('Meeting has not started');
      break;
    case 'INVALID_PARAMETERS':
      console.error('Invalid join parameters');
      break;
    default:
      console.error('Join failed:', error.message);
  }
}
```
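
Of these cases, only a meeting that has not started yet can resolve on its own, so it is the one worth retrying. This sketch assumes `error.reason` carries the `'MEETING_NOT_START'` value used in the `switch` statement and that `join()` can be called again after a rejection. `joinWhenStarted` and its retry defaults are hypothetical.

```javascript
// Hypothetical helper: retries join() at a fixed interval while the meeting has not started.
async function joinWhenStarted(client, joinOptions, { attempts = 5, delayMs = 10000 } = {}) {
  for (let attempt = 1; ; attempt++) {
    try {
      return await client.join(joinOptions);
    } catch (error) {
      // Rethrow other failures immediately, and give up after the last attempt.
      // Assumption: error.reason holds the code string.
      if (error.reason !== 'MEETING_NOT_START' || attempt >= attempts) {
        throw error;
      }
      await new Promise((resolve) => setTimeout(resolve, delayMs));
    }
  }
}
```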

## Comparison with Client View

| Feature | Component View | Client View |
|---------|----------------|-------------|
| **API Style** | Promises | Callbacks |
| **Password param** | `password` | `passWord` |
| **Container** | Custom element | Auto `#zmmtg-root` |
| **UI** | Embeddable | Full-page |
| **Preloading** | Not needed | `preLoadWasm()` |
| **Language** | Init option | `i18n.load()` |
| **Events** | `on()`/`off()` | `inMeetingServiceListener()` |
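
When porting join code from Client View, the first two rows affect the options object. A minimal sketch that drops the Client View `success` and `error` callbacks and passes the remaining keys through, so check those against the `client.join()` options above; `toComponentViewJoinOptions` is a hypothetical helper.

```javascript
// Hypothetical helper: converts Client View join options to Component View join options.
function toComponentViewJoinOptions(clientViewOptions) {
  // The callbacks are dropped because join() returns a promise instead.
  const { passWord, success, error, ...rest } = clientViewOptions;

  // Rename passWord to password, leaving the key out when no password was given.
  return passWord === undefined ? rest : { ...rest, password: passWord };
}
```

The logic from the old callbacks then moves into the `try` and `catch` branches around `await client.join(...)`.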

## Resources

- [Main Web SDK Skill](../SKILL.md)
- [Reference Index](references/README.md)
- [Error Codes](../troubleshooting/error-codes.md)
- [Common Issues](../troubleshooting/common-issues.md)
- [SharedArrayBuffer Setup](../concepts/sharedarraybuffer.md)
- [Official API Reference](https://marketplacefront.zoom.us/sdk/meeting/web/components/index.html)

## Operations

- [RUNBOOK.md](RUNBOOK.md) - 5-minute preflight and debugging checklist.
