# Component View Reference Index

Use this index to find the stable entry points for Component View behavior until the detailed per-method pages are expanded.

- [Component View Skill](../SKILL.md)
- [SharedArrayBuffer Setup](../../concepts/sharedarraybuffer.md)
- [Error Codes](../../troubleshooting/error-codes.md)
- [Common Issues](../../troubleshooting/common-issues.md)
- [Official API Reference](https://marketplacefront.zoom.us/sdk/meeting/web/components/index.html)
