# Browser Support for Zoom Meeting SDK Web

The Zoom Meeting SDK for Web supports each browser's current release and the **two versions** before it. This document details feature support by browser.

## Feature Support Matrix

| Feature | Chrome | Firefox | Safari | Edge | iOS/iPadOS | Android |
|---------|--------|---------|--------|------|------------|---------|
| **Video** | | | | | | |
| 720p Video (receive) | ✅ | ✅ | ✅ | ✅ | ✅ | ✅ |
| 720p Video (send) | ✅¹ | ✅¹ | ✅¹ | ✅¹ | ✅¹ | ✅¹ |
| 1080p (webinar attendees) | ✅¹ | ✅¹ | ✅¹ | ✅¹ | ✅¹ | ✅¹ |
| Gallery View (25 videos) | ✅ | ✅ | ✅² | ✅ | ✅ | ✅ |
| Virtual Background | ✅ | ✅ | ❌ | ✅ | ❌ | ❌ |
| WebRTC Video | ✅ | ❌ | ✅ | ✅ | ✅ | ✅ |
| **Audio** | | | | | | |
| Audio (receive) | ✅ | ✅ | ✅ | ✅ | ✅ | ✅ |
| Audio (send) | ✅ | ✅ | ✅ | ✅ | ✅ | ✅ |
| Background Noise Suppression | ✅¹ | ✅¹ | ✅¹ | ✅¹ | ✅¹ | ✅¹ |
| Share Tab Audio | ✅¹ | ❌ | ❌ | ✅¹ | ❌ | ❌ |
| Call In (PSTN) | ✅ | ✅ | ✅ | ✅ | ✅ | ✅ |
| Call Out (PSTN) | ✅ | ✅ | ✅ | ✅ | ✅ | ✅ |
| **Screen Sharing** | | | | | | |
| Screen Share (receive) | ✅ | ✅ | ✅ | ✅ | ✅ | ✅ |
| Screen Share (send) | ✅ | ✅ | ✅³ | ✅ | ❌ | ❌ |
| Remote Control (give) | ✅ | ✅ | ✅ | ✅ | ❌ | ❌ |
| Be Remote Controlled | ❌ | ❌ | ❌ | ❌ | ❌ | ❌ |
| **Meeting Features** | | | | | | |
| Breakout Rooms | ✅ | ✅ | ✅ | ✅ | ✅ | ✅ |
| Waiting Room | ✅ | ✅ | ✅ | ✅ | ✅ | ✅ |
| In-Meeting Chat | ✅ | ✅ | ✅ | ✅ | ✅ | ✅ |
| Chat - Send File | ✅ | ✅ | ✅ | ✅ | ✅ | ✅ |
| Cloud Recording | ✅ | ✅ | ✅ | ✅ | ✅ | ✅ |
| Closed Captioning | ✅ | ✅ | ✅ | ✅ | ✅ | ✅ |
| Live Transcription | ✅ | ✅ | ✅ | ✅ | ✅ | ✅ |
| Live Translation | ✅ | ✅ | ✅ | ✅ | ✅ | ✅ |
| RTMP Live Streaming | ✅ | ✅ | ✅ | ✅ | ✅ | ✅ |
| Webinar Q&A | ✅ | ✅ | ✅ | ✅ | ✅ | ✅ |
| **Whiteboard** | | | | | | |
| Whiteboard (view) | ✅ | ✅ | ✅ | ✅ | ✅ | ✅ |
| Whiteboard (edit) | ✅ | ✅ | ✅ | ✅ | ❌ | ❌ |
| **Other** | | | | | | |
| Stay Awake (Component View) | ✅⁴ | ❌ | ✅⁴ | ✅⁴ | ❌ | ❌ |
| Encryption (TLS 1.2 + AES-GCM) | ✅ | ✅ | ✅ | ✅ | ✅ | ✅ |
| End-to-End Encryption (E2EE) | ❌ | ❌ | ❌ | ❌ | ❌ | ❌ |

### Footnotes

1. **Requires SharedArrayBuffer** - Your server must send the `Cross-Origin-Opener-Policy` (COOP) and `Cross-Origin-Embedder-Policy` (COEP) headers. See [sharedarraybuffer.md](sharedarraybuffer.md).
2. **Safari Gallery View** - Requires Safari 17.0+, macOS Sonoma, and SDK v2.18.0+.
3. **Safari Screen Share** - Supported in Component View. Client View requires Safari 17+ on macOS 14 Sonoma or later.
4. **Stay Awake** - Chrome 116+, Edge 90+, Safari 16.4+. Uses [WakeLock API](https://developer.mozilla.org/en-US/docs/Web/API/WakeLock).
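
For footnote 1, here is a minimal sketch of sending the COOP/COEP pair from a Node.js server. It assumes a Connect/Express-style `(req, res, next)` middleware signature, and `crossOriginIsolation` is a hypothetical name, not part of the Zoom SDK.

```javascript
// Header pair that makes a page cross-origin isolated, which exposes SharedArrayBuffer.
const ISOLATION_HEADERS = {
  'Cross-Origin-Opener-Policy': 'same-origin',
  'Cross-Origin-Embedder-Policy': 'require-corp',
};

// Hypothetical middleware: sets both headers on the response, then passes control on.
function crossOriginIsolation(req, res, next) {
  for (const [name, value] of Object.entries(ISOLATION_HEADERS)) {
    res.setHeader(name, value);
  }
  next();
}

// Usage (assumes an Express app named `app`):
// app.use(crossOriginIsolation);
```

The page must also be served from a secure context (HTTPS or `localhost`). With `require-corp`, cross-origin subresources load only if they opt in through CORS or `Cross-Origin-Resource-Policy`, so recheck third-party assets after enabling it.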

## Version Support Policy

Zoom supports the current browser version plus two previous versions:

| If Current Version Is | Supported Versions |
|-----------------------|-------------------|
| Chrome 140 | 138, 139, 140 |
| Firefox 130 | 128, 129, 130 |
| Safari 18 | 16, 17, 18 |
| Edge 130 | 128, 129, 130 |
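
The policy can be sketched as a range check. This assumes major versions are consecutive integers and that you supply the current release number yourself; both function names are hypothetical.

```javascript
// Hypothetical helper: the current major version plus the two before it.
// Assumes the vendor numbers major releases consecutively.
function supportedVersions(current) {
  return [current - 2, current - 1, current];
}

// Hypothetical helper: true if `version` falls inside the supported window.
function isSupportedVersion(version, current) {
  return supportedVersions(current).includes(version);
}

console.log(supportedVersions(140).join(', ')); // 138, 139, 140
console.log(isSupportedVersion(137, 140)); // false
```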

## Mobile and Tablet Browser Support

### iOS and iPadOS

All browsers on iOS/iPadOS use the same WebKit engine (including Chrome and Firefox on iOS). Features are determined by **iOS version**, not browser version.

| iOS Version | Key Capabilities |
|-------------|------------------|
| iOS 15.2+ | SharedArrayBuffer support |
| iOS 16.4+ | 720p in landscape mode, WakeLock API (the SDK's Stay Awake feature remains unsupported on mobile) |
| iOS 17+ | Improved WebRTC performance |
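
Because capabilities accumulate with the OS version, the table can be encoded as minimum-version thresholds. This sketch assumes you already have the iOS version as a dotted string; `iosCapabilities` and the labels are hypothetical.

```javascript
// Thresholds from the table, as [major, minor] pairs. Labels are illustrative.
const IOS_THRESHOLDS = [
  { min: [15, 2], features: ['SharedArrayBuffer'] },
  { min: [16, 4], features: ['720p landscape', 'WakeLock'] },
  { min: [17, 0], features: ['improved WebRTC'] },
];

// Hypothetical helper: lists every capability whose threshold the version meets.
function iosCapabilities(version) {
  const [major, minor = 0] = version.split('.').map(Number);
  return IOS_THRESHOLDS
    .filter(({ min: [minMajor, minMinor] }) =>
      major > minMajor || (major === minMajor && minor >= minMinor))
    .flatMap(({ features }) => features);
}

console.log(iosCapabilities('16.4').join(', ')); // SharedArrayBuffer, 720p landscape, WakeLock
```

Major and minor parts are compared separately because parsing a version as a float misorders two-digit minors (`parseFloat('15.10')` is `15.1`).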

### Android

Most Android browsers are Chromium-based. Features depend on **Android OS version** and **Chrome version**.

| OS / Browser Version | Notes |
|----------------------|-------|
| Android 10+ | Full support |
| Chrome 112+ | 720p in landscape mode |

**Important**: Firefox for Android is NOT supported (it uses the GeckoView engine rather than Chromium).
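
One way to apply these rules is a user-agent heuristic, sketched below. `checkAndroidBrowser` and its return shape are hypothetical, and user-agent strings can be spoofed, so treat the result as a hint.

```javascript
// Hypothetical helper: classifies an Android browser from its user-agent string.
// Returns null for non-Android user agents.
function checkAndroidBrowser(userAgent) {
  if (!/Android/.test(userAgent)) return null;

  // Firefox for Android (GeckoView) is not supported.
  if (/Firefox\//.test(userAgent)) {
    return { engine: 'gecko', landscape720p: false };
  }

  // Chromium-based browsers expose their engine version in the Chrome/ token.
  const match = userAgent.match(/Chrome\/(\d+)/);
  if (!match) return { engine: 'unknown', landscape720p: false };
  return { engine: 'chromium', landscape720p: Number(match[1]) >= 112 };
}

// Usage in the browser:
// const result = checkAndroidBrowser(navigator.userAgent);
```

The sketch skips the Android 10+ check because recent Chrome releases send a reduced user agent that reports `Android 10` regardless of the real OS version.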

### Samsung Internet

Samsung Internet follows its [own versioning scheme](https://en.wikipedia.org/wiki/Samsung_Internet#History) but is Chromium-based:

| Samsung Internet | Chromium Base |
|------------------|---------------|
| 20.0 | Chromium 106 |
| 21.0 | Chromium 111 |
| 22.0 | Chromium 118 |
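
Rather than hard-coding this mapping, you can usually read the Chromium base directly from the user agent. This sketch assumes the string carries both a `SamsungBrowser/` and a `Chrome/` token; `samsungVersions` and the sample string are hypothetical.

```javascript
// Hypothetical helper: returns both version numbers, or null if either token is missing.
function samsungVersions(userAgent) {
  const samsung = userAgent.match(/SamsungBrowser\/(\d+\.\d+)/);
  const chromium = userAgent.match(/Chrome\/(\d+)/);
  if (!samsung || !chromium) return null;
  return { samsung: samsung[1], chromium: Number(chromium[1]) };
}

// Illustrative user agent; in the browser, pass navigator.userAgent instead.
const sampleUA = 'Mozilla/5.0 (Linux; Android 13) SamsungBrowser/20.0 Chrome/106.0.0.0 Mobile Safari/537.36';
console.log(samsungVersions(sampleUA).chromium); // 106
```

Compare the `chromium` value, not the Samsung Internet version, against Chrome thresholds such as 112+ for landscape 720p.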

### Tablets

| Device Type | Browser Support |
|-------------|-----------------|
| iPad | Same as iOS Safari |
| Android Tablets | Same as Android browsers |
| Microsoft Surface | Same as Windows desktop browsers |
| Chromebooks | Same as Chrome desktop |
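
Mapping a device to one of these rows is mostly a user-agent check, except that Safari on iPadOS sends a Mac user agent by default. This heuristic sketch assumes a "Mac" reporting more than one touch point is an iPad; `supportProfile` and its labels are hypothetical.

```javascript
// Hypothetical helper: picks the table row to apply, given a navigator-like object.
function supportProfile({ userAgent, maxTouchPoints = 0 }) {
  // Assumption: a Macintosh user agent with multi-touch input is an iPad in desktop mode.
  const isIPad = /iPad/.test(userAgent) ||
    (/Macintosh/.test(userAgent) && maxTouchPoints > 1);

  if (isIPad) return 'iOS Safari';
  if (/Android/.test(userAgent)) return 'Android';
  if (/CrOS/.test(userAgent)) return 'Chrome desktop';
  if (/Windows/.test(userAgent)) return 'Windows desktop';
  return 'other';
}

// Usage in the browser:
// const profile = supportProfile(navigator);
```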

## WebRTC Support Details

WebRTC video is supported on:

- **Chrome**: Windows, macOS, Android, iOS, ChromeOS
- **Edge**: Windows
- **Safari**: macOS, iOS (WebKit-based browsers)

Support on Android also varies with hardware: some device models have their own limitations, so test on the devices you target.
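
Support depends on the browser and OS together, so a lookup keyed on both is a natural encoding. This sketch assumes you have already identified the browser and OS; the lowercase keys and `supportsWebRTCVideo` are hypothetical.

```javascript
// Browser/OS pairs from the list above. Key names are illustrative.
const WEBRTC_VIDEO = new Map([
  ['chrome', ['windows', 'macos', 'android', 'ios', 'chromeos']],
  ['edge', ['windows']],
  ['safari', ['macos', 'ios']],
]);

// Hypothetical helper: unlisted browsers (such as Firefox) return false.
function supportsWebRTCVideo(browser, os) {
  return WEBRTC_VIDEO.get(browser)?.includes(os) ?? false;
}

console.log(supportsWebRTCVideo('edge', 'windows')); // true
console.log(supportsWebRTCVideo('edge', 'macos')); // false
```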

## Content Security Policy (CSP)

If you use Content Security Policy headers, configure them to allow the Zoom SDK. The policy below is split across lines for readability; send it as a single-line header value:

```
Content-Security-Policy: 
  default-src 'self';
  base-uri 'self';
  worker-src blob:;
  style-src 'self' 'unsafe-inline';
  script-src 'self' 'unsafe-inline' 'unsafe-eval' https://zoom.us *.zoom.us dmogdx0jrul3u.cloudfront.net blob:;
  connect-src 'self' https://zoom.us https://*.zoom.us wss://*.zoom.us;
  img-src 'self' https:;
  media-src 'self' https:;
  font-src 'self' https:;
```
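
To keep the policy readable in source while still emitting one header line, you can build it from an object. This sketch uses the same directives as the policy above; `CSP_DIRECTIVES` and `buildCsp` are hypothetical names.

```javascript
// Same directives and sources as the policy above.
const CSP_DIRECTIVES = {
  'default-src': ["'self'"],
  'base-uri': ["'self'"],
  'worker-src': ['blob:'],
  'style-src': ["'self'", "'unsafe-inline'"],
  'script-src': [
    "'self'", "'unsafe-inline'", "'unsafe-eval'",
    'https://zoom.us', '*.zoom.us', 'dmogdx0jrul3u.cloudfront.net', 'blob:',
  ],
  'connect-src': ["'self'", 'https://zoom.us', 'https://*.zoom.us', 'wss://*.zoom.us'],
  'img-src': ["'self'", 'https:'],
  'media-src': ["'self'", 'https:'],
  'font-src': ["'self'", 'https:'],
};

// Hypothetical helper: joins sources with spaces and directives with semicolons.
function buildCsp(directives) {
  return Object.entries(directives)
    .map(([name, sources]) => `${name} ${sources.join(' ')}`)
    .join('; ');
}

// Usage (assumes a Node.js http.ServerResponse named `res`):
// res.setHeader('Content-Security-Policy', buildCsp(CSP_DIRECTIVES));
```

Keywords such as `'self'` need their single quotes inside the header value; host and scheme sources such as `blob:` must not be quoted.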

### CSP Error: WebAssembly.instantiate()

If you see this error:

```
CompileError: WebAssembly.instantiate(): Refused to compile...
```

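Your policy is blocking WebAssembly compilation. Add `'unsafe-eval'` or, if the browser supports it, the narrower `'wasm-unsafe-eval'` (which allows WebAssembly but not JavaScript `eval()`) to your `script-src` directive.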
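
To catch this before joining a meeting, you can try compiling an empty WebAssembly module. This is a minimal probe, not an SDK feature; `canCompileWasm` is a hypothetical name.

```javascript
// Hypothetical probe: returns false if WebAssembly is missing or compilation is refused.
function canCompileWasm() {
  try {
    // Smallest valid module: the "\0asm" magic number followed by version 1.
    const bytes = Uint8Array.of(0x00, 0x61, 0x73, 0x6d, 0x01, 0x00, 0x00, 0x00);
    new WebAssembly.Module(bytes);
    return true;
  } catch {
    return false;
  }
}

if (!canCompileWasm()) {
  console.warn("WebAssembly unavailable: check script-src for 'wasm-unsafe-eval' or 'unsafe-eval'.");
}
```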

## Known Limitations

### All Browsers
- **E2EE not supported** on any web browser
- **Cannot be remote-controlled** by another participant (browsers don't expose this capability)

### Safari
- No virtual background support
- Screen share (send) in Client View requires Safari 17+ on macOS 14 Sonoma or later
- No tab audio sharing

### Firefox
- No WebRTC video (video still works through a different implementation)
- No tab audio sharing
- No Stay Awake feature

### Mobile (iOS/Android)
- No screen share sending
- No virtual backgrounds
- No whiteboard editing
- No Stay Awake feature
- No remote control (give)
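
These lists can drive which controls your own UI hides. A minimal sketch, assuming you classify each user as `safari`, `firefox`, `mobile`, or something else; the feature keys and `unsupportedFeatures` are hypothetical and are not SDK identifiers.

```javascript
// Unavailable in every browser. All keys here are illustrative.
const ALWAYS_UNSUPPORTED = ['e2ee', 'beRemoteControlled'];

// Per-platform limitations. Safari screen share is omitted because it depends on version and view.
const PLATFORM_LIMITS = new Map([
  ['safari', ['virtualBackground', 'tabAudio']],
  ['firefox', ['webrtcVideo', 'tabAudio', 'stayAwake']],
  // tabAudio on mobile comes from the feature matrix.
  ['mobile', ['screenShareSend', 'virtualBackground', 'whiteboardEdit', 'stayAwake', 'remoteControl', 'tabAudio']],
]);

// Hypothetical helper: global limits plus any platform-specific ones.
function unsupportedFeatures(platform) {
  return new Set([...ALWAYS_UNSUPPORTED, ...(PLATFORM_LIMITS.get(platform) ?? [])]);
}

console.log(unsupportedFeatures('safari').has('virtualBackground')); // true
console.log(unsupportedFeatures('chrome').has('virtualBackground')); // false
```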

## Checking Browser Compatibility

### In Your Application

```javascript
// Client View
const requirements = ZoomMtg.checkSystemRequirements();
console.log('Browser compatible:', requirements.browserInfo);

// Component View
const requirements = client.checkSystemRequirements();
console.log('Video supported:', requirements.video);
console.log('Audio supported:', requirements.audio);
console.log('Screen share supported:', requirements.screen);
```

### Feature Detection

```javascript
// Check SharedArrayBuffer for HD features
const hasHD = typeof SharedArrayBuffer === 'function';

// Check screen capture support
const hasScreenShare = navigator.mediaDevices && 
                       typeof navigator.mediaDevices.getDisplayMedia === 'function';

// Check WebRTC support
const hasWebRTC = !!(window.RTCPeerConnection || 
                     window.webkitRTCPeerConnection || 
                     window.mozRTCPeerConnection);

// Check WakeLock support (Stay Awake)
const hasWakeLock = 'wakeLock' in navigator;
```

## Recommendations

### For Maximum Compatibility
1. Use Chrome or Edge on desktop
2. Enable SharedArrayBuffer headers for HD features
3. Test on iOS Safari for mobile users
4. Provide fallback messaging for unsupported features
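
Step 4 can be sketched by turning each failed feature check into a user-facing notice. `fallbackMessages` and the message wording are hypothetical; the global object is passed in so the function can be tested outside a browser.

```javascript
// Hypothetical helper: `env` is a window-like object.
function fallbackMessages(env) {
  const nav = env.navigator ?? {};
  const messages = [];

  if (typeof env.SharedArrayBuffer !== 'function') {
    messages.push('Sending HD video and noise suppression are unavailable.');
  }
  if (typeof nav.mediaDevices?.getDisplayMedia !== 'function') {
    messages.push('You can view shared screens but cannot share your own.');
  }
  if (!('wakeLock' in nav)) {
    messages.push('Your screen may turn off during the meeting.');
  }
  return messages;
}

// Usage in the browser:
// fallbackMessages(window).forEach((msg) => console.warn(msg));
```

These checks detect browser APIs only, so a passing check does not override a ❌ in the feature matrix.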

### For Virtual Backgrounds
- Require Chrome, Edge, or Firefox (desktop only)
- Ensure SharedArrayBuffer is enabled
- Safari users won't have this feature
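
All three conditions must hold before you offer the option. A minimal sketch, assuming you detect the browser and device type yourself; the function and its parameters are hypothetical.

```javascript
// Hypothetical gate: desktop Chrome, Edge, or Firefox with SharedArrayBuffer available.
function canOfferVirtualBackground({ browser, isMobile, hasSharedArrayBuffer }) {
  return !isMobile &&
    hasSharedArrayBuffer &&
    ['chrome', 'edge', 'firefox'].includes(browser);
}

console.log(canOfferVirtualBackground({ browser: 'safari', isMobile: false, hasSharedArrayBuffer: true })); // false
```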

### For Screen Sharing
- Desktop browsers only
- Client View on Safari requires Safari 17+ on macOS Sonoma or later
- Component View also works on earlier Safari versions
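
These rules can be combined into one check before showing a share button. This sketch assumes you supply the platform details; `canSendScreenShare` and its parameters are hypothetical.

```javascript
// Hypothetical gate. `view` is 'client' or 'component'; macOS Sonoma is version 14.
function canSendScreenShare({ browser, isMobile, view, safariMajor = 0, macosMajor = 0 }) {
  if (isMobile) return false;

  // Only Client View on Safari carries a version requirement.
  if (browser === 'safari' && view === 'client') {
    return safariMajor >= 17 && macosMajor >= 14;
  }
  return ['chrome', 'edge', 'firefox', 'safari'].includes(browser);
}

const oldSafari = { browser: 'safari', isMobile: false, safariMajor: 16, macosMajor: 13 };
console.log(canSendScreenShare({ ...oldSafari, view: 'client' })); // false
console.log(canSendScreenShare({ ...oldSafari, view: 'component' })); // true
```

Safari's user agent reports a frozen macOS version (`10_15_7`), so `macosMajor` cannot be read from it; leaving it at the default of `0` fails closed for Client View.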

## Official Resources

- [Zoom Web Client Features](https://support.zoom.com/hc/en/article?id=zm_kb&sysparm_article=KB0064261)
- [Zoom Platform Comparison](https://support.zoom.com/hc/en/article?id=zm_kb&sysparm_article=KB0065520)
