# Client View (Basic) Example

Minimal "get it to join" shape for Client View. Use it when you want the smallest possible starting point before layering in more configuration.

## When To Use

- You want the classic Zoom Web Client look.
- You are OK with callback-style APIs and less UI customization than Component View offers.
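
"Callback-style" is assumed here to mean that a method takes one options object carrying `success` and `error` callbacks instead of returning a promise. If the rest of your code uses `async`/`await`, a small adapter can bridge the two. This is a sketch under that assumption, and `CallbackOptions` and `toPromise` are hypothetical names, not part of the SDK.

```typescript
// Assumed shape: results are reported through these two callbacks.
interface CallbackOptions {
  success: (result?: unknown) => void;
  error: (reason?: unknown) => void;
}

// Hypothetical adapter: calls `method` with the given options plus callbacks
// that resolve the promise on success and reject it on error.
function toPromise<T extends object>(
  method: (options: T & CallbackOptions) => void,
  options: T,
): Promise<unknown> {
  return new Promise((resolve, reject) => {
    method({ ...options, success: resolve, error: reject });
  });
}
```

Usage might look like `await toPromise((o) => ZoomMtg.init(o), { leaveUrl })`, assuming `ZoomMtg.init` accepts those options. The arrow function keeps the method call bound to its object.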

## Next

- Read `../client-view/SKILL.md` for the full integration flow and configuration options.
