# Component View (React) Example

Minimal "get it to join" pattern for Component View in a React app. Use it as a starting point before adding custom layout, state, and event handling.
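
A minimal sketch of the join flow, using the Component View client's Promise-returning `init` and `join` methods. The `EmbeddedClient` and `JoinOptions` types and the `joinMeeting` helper are hypothetical, and the option names (`zoomAppRoot`, `language`, `signature`, `sdkKey`, `meetingNumber`, `userName`, `password`) are the ones passed to `init` and `join`.

```typescript
// Hypothetical type: the join fields used here.
interface JoinOptions {
  signature: string; // Fetched from your backend, not generated in the browser.
  sdkKey: string; // Returned by your backend with the signature.
  meetingNumber: string;
  userName: string;
  password?: string;
}

// Hypothetical type: the subset of the Component View client used here.
interface EmbeddedClient {
  init(options: { zoomAppRoot: HTMLElement; language: "en-US" }): Promise<unknown>;
  join(options: JoinOptions): Promise<unknown>;
}

// Hypothetical helper: initialize into a container element, then join.
async function joinMeeting(
  client: EmbeddedClient,
  root: HTMLElement | null, // A React ref's `current` is null until the element mounts.
  options: JoinOptions,
): Promise<void> {
  if (root === null) {
    throw new Error("Meeting container is not mounted");
  }
  // If init rejects, the error propagates and join is never called.
  await client.init({ zoomAppRoot: root, language: "en-US" });
  await client.join(options);
}
```

To wire this into a component, create a ref with `useRef<HTMLDivElement>(null)`, render `<div ref={rootRef} />`, and call `joinMeeting(client, rootRef.current, options)` from a button's click handler, catching rejections to show an error. Joining on click rather than in a mount effect avoids a double join under React Strict Mode, which runs effects an extra time in development.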

## When To Use

- You want to embed the meeting experience inside your own UI.
- You want Promise-based APIs and more control over layout.

## Next

- Read `../component-view/SKILL.md` for the full integration and event patterns.
