---
title: "Web Component View: Breakout Rooms (What’s Possible)"
---

# Web Component View: Breakout Rooms (What’s Possible)

This page addresses questions like: “How do I create breakout rooms in Component View?”

## First: Confirm Context

- Are you **host** or **participant**?
- Are you using **Client View** (`ZoomMtg`) or **Component View** (`ZoomMtgEmbedded`)?
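
If the user shares code, the view can often be inferred from which identifier it uses. The sketch below assumes the snippet keeps the `ZoomMtg` / `ZoomMtgEmbedded` names unaliased. `detectView` and `SdkView` are hypothetical names, not part of the SDK.

```typescript
// Hypothetical helper (not an SDK API): guess the view from a pasted snippet.
// Assumption: the snippet uses the identifiers as-is, without import aliases.
type SdkView = "client" | "component" | "both" | "unknown";

function detectView(source: string): SdkView {
  // Word boundaries matter: "ZoomMtg" is a prefix of "ZoomMtgEmbedded",
  // so a plain substring check would misreport Component View as Client View.
  const usesClient = /\bZoomMtg\b/.test(source);
  const usesComponent = /\bZoomMtgEmbedded\b/.test(source);

  if (usesClient && usesComponent) return "both";
  if (usesComponent) return "component";
  if (usesClient) return "client";
  return "unknown";
}
```

Treat `"both"` and `"unknown"` as a cue to ask the user directly. The role (host or participant) still has to be confirmed separately.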

## Reality Check

Breakout rooms are a host-controlled feature. Even when the SDK UI supports them, creating, opening, or closing rooms programmatically often requires:

- the correct role (host or co-host)
- breakout rooms enabled for the meeting
- an API that supports the operation in the view type you’re using
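
These requirements can be sketched as a pre-flight check that reports every unmet condition at once. `BreakoutContext`, its fields, and `breakoutBlockers` are hypothetical. The sketch assumes your app has already gathered these values, and it does not call the SDK.

```typescript
// Hypothetical types and helper (not SDK APIs).
// Assumption: the caller fills in these values from its own app state.
type Role = "host" | "co-host" | "participant";

interface BreakoutContext {
  role: Role;
  breakoutRoomsEnabled: boolean; // enabled for this meeting
  viewSupportsApi: boolean; // needed API confirmed for the current view
}

// Returns one message per unmet requirement; an empty array means none were found.
function breakoutBlockers(ctx: BreakoutContext): string[] {
  const blockers: string[] = [];
  if (ctx.role !== "host" && ctx.role !== "co-host") {
    blockers.push("user is not host or co-host");
  }
  if (!ctx.breakoutRoomsEnabled) {
    blockers.push("breakout rooms are not enabled for the meeting");
  }
  if (!ctx.viewSupportsApi) {
    blockers.push("required API is not available in this view");
  }
  return blockers;
}
```

Collecting all blockers instead of stopping at the first avoids a round of fix-and-retry per condition. An empty result does not guarantee the call will succeed, so SDK errors still need handling.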

## Where to Look Next

- Feature support table and Component View reference:
  - `meeting-sdk/web/component-view/SKILL.md`
- Client View examples often show breakout room API methods on `ZoomMtg`:
  - `meeting-sdk/web/client-view/SKILL.md`
- Cross-platform breakout room notes:
  - `meeting-sdk/references/breakout-rooms.md`

## Recommended Answer Pattern

1. If the user is on Component View:
   - confirm whether they want to automate breakout rooms or only use the built-in UI
2. If they need automation:
   - identify the exact SDK version and view type
   - confirm that the needed API exists for that view and version (don’t assume parity between Client View and Component View)
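
One way to check for the needed API is runtime feature detection on the SDK object the app actually uses. This is a minimal sketch: `missingMethods` is a hypothetical helper, and `fakeClient`, `exampleCreateRooms`, and `exampleOpenRooms` are placeholders, not real SDK names. Substitute the method names documented for the installed SDK version.

```typescript
// Hypothetical helper (not an SDK API): list required methods the object lacks.
function missingMethods(sdk: object, required: string[]): string[] {
  const target = sdk as Record<string, unknown>;
  // Property lookup also finds methods inherited through the prototype chain.
  return required.filter((name) => typeof target[name] !== "function");
}

// Placeholder standing in for the real SDK object; method names are invented.
const fakeClient = {
  exampleCreateRooms: (): void => {},
};

const missing = missingMethods(fakeClient, [
  "exampleCreateRooms",
  "exampleOpenRooms",
]);

if (missing.length > 0) {
  console.log(`Not available in this view: ${missing.join(", ")}`);
}
```

A method being present only shows that it is exposed. Role and meeting settings can still block the operation, so pair this check with the reference docs for that SDK version.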
