---
title: "Web Component View: UI Customization and Limitations"
---

# Web Component View: UI Customization and Limitations

This page answers common questions such as:

- “How do I hide meeting info / passcode / invite URL?”
- “How do I remove Participants / Audio / Video / Share buttons?”
- “Can I fully customize the Meeting SDK UI?”

## First: Confirm View Type

- **Component View** (commonly installed via npm): the code calls `ZoomMtgEmbedded.createClient()`
- **Client View** (commonly loaded via CDN): the code calls `ZoomMtg.*`

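The two views expose different customization options, so confirm which one is in use before recommending any. This page covers Component View.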
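When the code is not at hand, a quick runtime check can narrow it down. This is a minimal sketch, assuming script-tag builds expose `ZoomMtgEmbedded` and `ZoomMtg` as globals; `loadedViews` is a hypothetical helper, not part of the SDK.

```javascript
// Hypothetical helper: reports which SDK objects are present on `scope`.
// Assumption: script-tag builds expose ZoomMtgEmbedded / ZoomMtg as globals.
function loadedViews(scope) {
  const views = [];
  // Component View is recognized by its createClient() factory.
  if (typeof scope.ZoomMtgEmbedded?.createClient === 'function') {
    views.push('component');
  }
  // Client View calls methods directly on the ZoomMtg object.
  if (scope.ZoomMtg) {
    views.push('client');
  }
  return views;
}
```

Run `loadedViews(window)` in the browser console. An empty result may simply mean the SDK is bundled from npm, in which case the import statements are the place to look.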

## Component View Customization Entry Point

Pass Component View customization options to `client.init({ customize: { ... } })`.

The most commonly used option is `customize.meetingInfo`, which controls the fields shown in the SDK’s “meeting info” UI.
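A minimal sketch of where `customize` sits in the `init` call. The `zoomAppRoot` and `language` options and the `'topic'` / `'host'` field names are assumptions to verify against your SDK version; `initComponentView` is a hypothetical wrapper.

```javascript
// Hypothetical wrapper. `client` is the object returned by
// ZoomMtgEmbedded.createClient(); `rootElement` is the DOM node to render into.
function initComponentView(client, rootElement) {
  return client.init({
    zoomAppRoot: rootElement, // assumption: option name for the mount point
    language: 'en-US', // assumption: option name and locale value
    customize: {
      // Assumption: an array of the field names to display.
      meetingInfo: ['topic', 'host'],
    },
  });
}
```

For example, `initComponentView(ZoomMtgEmbedded.createClient(), document.getElementById('zoom-root'))`, where `zoom-root` is a placeholder element id.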

Example references:
- `meeting-sdk/web/component-view/SKILL.md` (Customize Object section)
- `meeting-sdk/web/SKILL.md` (Key options snippet)

## Hiding “Meeting Info” (Topic/Meeting Number/Passcode/Invite)

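Set `customize.meetingInfo` to the fields you want displayed and leave out the ones you want hidden.

Important: this controls only what the **SDK UI displays**. It does not change the meeting’s underlying security settings, so a hidden passcode or invite URL remains valid for anyone who already has it.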
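One way to hide the meeting number, passcode, and invite URL is to start from the full field list and filter those entries out. This is a sketch: the field names are assumptions that may differ across SDK versions, and `visibleMeetingInfo` is a hypothetical helper.

```javascript
// Assumption: field names accepted by customize.meetingInfo.
// Check them against the reference for your SDK version.
const MEETING_INFO_FIELDS = [
  'topic', 'host', 'mn', 'pwd', 'telPwd',
  'invite', 'participant', 'dc', 'enctype',
];

// Hypothetical helper: returns every known field except those in `hidden`.
function visibleMeetingInfo(hidden) {
  // Reject unknown names so a typo does not leave a field visible.
  const unknown = hidden.filter((name) => !MEETING_INFO_FIELDS.includes(name));
  if (unknown.length > 0) {
    throw new Error(`Unknown meetingInfo field(s): ${unknown.join(', ')}`);
  }
  return MEETING_INFO_FIELDS.filter((name) => !hidden.includes(name));
}

// Pass this object as `customize` in client.init(...).
const customize = {
  meetingInfo: visibleMeetingInfo(['mn', 'pwd', 'telPwd', 'invite']),
};

console.log(customize.meetingInfo.join(', '));
// prints "topic, host, participant, dc, enctype"
```

Throwing on an unrecognized name is deliberate: writing `'passcode'` instead of `'pwd'` would otherwise filter nothing and leave the passcode on screen.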

## Removing Default Buttons (Participants/Audio/Video/Share)

Forum questions often expect more control than the SDK offers. It supports **adding** custom toolbar buttons, but removing all built-in controls is not always supported, and overriding the Zoom UI with CSS is brittle and can break across SDK updates.
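For the supported direction (adding a button), a minimal sketch follows. The `customize.toolbar.buttons` path and the `text` / `className` / `onClick` keys are assumptions to verify against your SDK version; `withToolbarButton`, the label, and the class name are hypothetical.

```javascript
// Hypothetical helper: returns a copy of `customize` with one more button.
// Assumption: custom buttons live under customize.toolbar.buttons and use
// the keys text, className, and onClick.
function withToolbarButton(customize, button) {
  const existing = customize.toolbar?.buttons ?? [];
  return {
    ...customize,
    toolbar: { ...customize.toolbar, buttons: [...existing, button] },
  };
}

// Pass this object as `customize` in client.init(...).
const customize = withToolbarButton({}, {
  text: 'Help', // placeholder label
  className: 'app-help-button', // placeholder class owned by your app
  onClick: () => console.log('Help clicked'),
});
```

This only appends to the list of custom buttons; nothing in it touches the built-in Participants, Audio, Video, or Share controls.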

Recommended answer pattern:

1. Ask exactly which controls they want removed and why (UX vs. compliance).
2. If it’s a compliance/policy requirement (e.g. “prevent recording/screen capture”), treat it as **not solvable through the SDK UI alone**: hiding a button does not remove the underlying capability.
3. If it’s a UX requirement:
   - prefer supported `customize` options
   - if none applies, set expectations about what is and isn’t controllable

## Don’t Use CSS Hacks as a Primary Strategy

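You *can* sometimes hide elements with CSS selectors, but:
- it is fragile, because the selectors depend on SDK markup that can change between versions
- it can break accessibility and in-meeting user flows
- it may conflict with intended product behavior

Use the supported `customize` options first.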

