---
title: "Web: SharedArrayBuffer and Gallery View"
---

# Web: SharedArrayBuffer and Gallery View

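Many Meeting SDK Web issues that mention gallery view or performance are caused by missing cross-origin isolation. Browsers generally expose `SharedArrayBuffer` (SAB) only to cross-origin isolated pages, so features that depend on it are unavailable when isolation is missing.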

## What to Ask

- Are they using **Client View** (CDN) or **Component View** (npm)?
- Is the app served over **HTTPS**? Cross-origin isolation requires a secure context.
- Does the browser report `crossOriginIsolated === true`?
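
The HTTPS and isolation questions can usually be answered with one paste into the DevTools console. This is a minimal sketch: `describeIsolation` is a hypothetical helper, not part of the Meeting SDK, and the `framed` field is an extra added here because embedding can affect isolation.

```javascript
// Hypothetical helper: reports the browser state relevant to isolation.
// `env` defaults to the global object (`window` in a browser page).
function describeIsolation(env = globalThis) {
  return {
    protocol: env.location?.protocol ?? "unknown",
    // True for HTTPS pages and for localhost.
    secureContext: env.isSecureContext === true,
    crossOriginIsolated: env.crossOriginIsolated === true,
    // True when the page runs inside an iframe.
    framed: env.top !== env.self,
  };
}

console.table(describeIsolation());
```

If `secureContext` is `false`, fix that first, since the isolation headers have no effect on an insecure page.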

## Symptoms

- “SharedArrayBuffer is not defined”
- “Your browser doesn’t support gallery view”
- Performance degradation on certain machines or browsers
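
The first message is the `ReferenceError` thrown when code names `SharedArrayBuffer` on a page where the browser has hidden it. App code can avoid it by feature-detecting instead. In this sketch, `pickLayout` is a hypothetical app-level helper, and it offers gallery view only when `SharedArrayBuffer` is available, because gallery view requires it.

```javascript
// Hypothetical helper: chooses which layout the app's own UI should offer.
function pickLayout(env = globalThis) {
  // Reading a missing property yields undefined rather than throwing.
  const hasSharedMemory = typeof env.SharedArrayBuffer === "function";
  // Gallery view requires SharedArrayBuffer.
  return hasSharedMemory ? "gallery" : "speaker";
}

console.log(`Offering layout: ${pickLayout()}`);
```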

## What to Do

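1. Serve the app with `Cross-Origin-Opener-Policy: same-origin` (COOP) and `Cross-Origin-Embedder-Policy: require-corp` (COEP, or `credentialless` where the browser supports it) so that `crossOriginIsolated` can become `true`.
2. Avoid embedding the app in contexts that break isolation, such as an iframe whose top-level page is not isolated, a cross-origin iframe without `allow="cross-origin-isolated"`, or a proxy that strips the headers.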
3. If the environment cannot be isolated (enterprise proxy, incompatible embeds), treat gallery view / HD features as best-effort and fall back gracefully.
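
Step 1 can be sketched as Express/Connect-style middleware. The server framework is an assumption, `crossOriginIsolation` is a hypothetical name, and the same two headers could equally be set in a reverse proxy or hosting config.

```javascript
// The header pair that opts a document into cross-origin isolation.
const ISOLATION_HEADERS = {
  "Cross-Origin-Opener-Policy": "same-origin",
  "Cross-Origin-Embedder-Policy": "require-corp",
};

// Hypothetical middleware: adds both headers to every response it sees.
function crossOriginIsolation(req, res, next) {
  for (const [name, value] of Object.entries(ISOLATION_HEADERS)) {
    res.setHeader(name, value);
  }
  next();
}

// Assumed Express usage, registered before any static-file handler:
//   app.use(crossOriginIsolation);
```

Both headers have side effects worth testing. `require-corp` blocks cross-origin subresources that do not opt in through CORS or `Cross-Origin-Resource-Policy`, and `same-origin` severs `window.opener` for cross-origin popups, which can break popup-based login flows.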

## Debug Checklist

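- In the DevTools console:
  - `window.crossOriginIsolated` should be `true` for features that depend on `SharedArrayBuffer`.
- Verify the required headers are present on **all** relevant responses (HTML + JS + WASM): COOP and COEP on the top-level document, COEP on nested frames and worker scripts, and, under `require-corp`, CORS or `Cross-Origin-Resource-Policy` on cross-origin resources.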
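
The header check for the HTML document can be scripted from the console. This is a sketch with hypothetical helper names, and it assumes the server answers a `fetch` with the same headers it sends on navigation.

```javascript
// Hypothetical helper: lists COOP/COEP problems for a document response.
// `headers` needs a get(name) method, like the fetch Headers object.
function findIsolationProblems(headers) {
  // Drop parameters such as `; report-to="..."` before comparing.
  const read = (name) => (headers.get(name) ?? "").split(";")[0].trim();
  const problems = [];

  const coop = read("cross-origin-opener-policy");
  if (coop !== "same-origin") {
    problems.push(`COOP is "${coop}", expected "same-origin"`);
  }

  const coep = read("cross-origin-embedder-policy");
  if (coep !== "require-corp" && coep !== "credentialless") {
    problems.push(`COEP is "${coep}", expected "require-corp" or "credentialless"`);
  }
  return problems;
}

// Hypothetical helper: re-requests a same-origin page, bypassing the HTTP cache.
async function auditDocument(url) {
  const response = await fetch(url, { cache: "no-store" });
  return findIsolationProblems(response.headers);
}

// In the DevTools console:
//   await auditDocument(location.href)
```

Cross-origin responses hide these headers from `fetch` unless the server exposes them, so inspect CDN-hosted JS and WASM in the Network tab instead.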

