---
title: "Web: Performance and CPU (Meeting SDK)"
---

# Web: Performance and CPU (Meeting SDK)

Most performance questions about the Meeting SDK on the web come down to resource usage (mainly CPU) and browser rendering constraints.

## Clarify the Integration

- Client View vs Component View
- Expected participant count and whether gallery view is required
- Target devices (low-end laptops, thin clients, mobile browsers)
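
These answers can be turned into a rough triage step. The sketch below is illustrative only: `IntegrationProfile`, `DeviceSignals`, `cpuRiskNotes`, and every numeric threshold are assumptions, not Zoom APIs or published Zoom limits. The two device fields mirror the browser's `navigator.hardwareConcurrency` and `navigator.deviceMemory`.

```typescript
// Hypothetical shape for the answers gathered about the integration.
interface IntegrationProfile {
  view: "client" | "component";
  participants: number;
  galleryView: boolean;
}

// Optional because not every browser exposes these values.
interface DeviceSignals {
  hardwareConcurrency?: number; // logical CPU cores
  deviceMemory?: number; // approximate RAM in GB
}

// Assumed thresholds for illustration; tune them from your own profiling.
const LOW_CORES = 4;
const LOW_MEMORY_GB = 4;
const LARGE_GALLERY = 9;

// Hypothetical helper: returns one note per risk factor it finds.
function cpuRiskNotes(profile: IntegrationProfile, device: DeviceSignals): string[] {
  const notes: string[] = [];
  if (profile.galleryView && profile.participants > LARGE_GALLERY) {
    notes.push("large gallery view");
  }
  if (profile.view === "component") {
    // Assumption: the host page's own UI work competes with the embedded meeting.
    notes.push("host page UI runs alongside the meeting");
  }
  // Missing signals are treated as unknown, not as low.
  if (device.hardwareConcurrency !== undefined && device.hardwareConcurrency <= LOW_CORES) {
    notes.push("few CPU cores");
  }
  if (device.deviceMemory !== undefined && device.deviceMemory <= LOW_MEMORY_GB) {
    notes.push("low memory");
  }
  return notes;
}
```

In a browser, `navigator` can be passed as the second argument. Treat the result as a hint for where to profile first, since these signals are coarse.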

## General Levers

- Set realistic expectations: rendering multiple video streams in a browser is CPU-heavy.
- Avoid extra DOM/layout work around the meeting container.
- Ensure SharedArrayBuffer / cross-origin isolation is configured when required (see `sharedarraybuffer-gallery-view.md`).
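
A quick runtime check can confirm whether isolation actually took effect. This is a minimal sketch that reads the standard browser globals `isSecureContext`, `crossOriginIsolated`, and `SharedArrayBuffer`; the `IsolationEnv` type and `isolationProblems` helper are hypothetical names, not part of the Meeting SDK.

```typescript
// Hypothetical subset of `window`, injected so the check is easy to test.
interface IsolationEnv {
  isSecureContext?: boolean;
  crossOriginIsolated?: boolean;
  SharedArrayBuffer?: unknown;
}

// Hypothetical helper: returns an empty array when all three checks pass.
function isolationProblems(env: IsolationEnv): string[] {
  const problems: string[] = [];
  if (!env.isSecureContext) {
    problems.push("page is not a secure context (use HTTPS or localhost)");
  }
  if (!env.crossOriginIsolated) {
    // Typically enabled by these document response headers:
    //   Cross-Origin-Opener-Policy: same-origin
    //   Cross-Origin-Embedder-Policy: require-corp
    problems.push("page is not cross-origin isolated (check COOP/COEP headers)");
  }
  if (typeof env.SharedArrayBuffer !== "function") {
    problems.push("SharedArrayBuffer is unavailable");
  }
  return problems;
}
```

Call `isolationProblems(window)` on the page that hosts the meeting, in the deployed environment, because proxies and CDNs can serve different headers than a local dev server.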

## Practical Checks

- Confirm the meeting container is not constantly re-rendering (for example, from React state update loops around the Zoom root element).
- Check for global CSS resets that affect the meeting layout and cause expensive reflows.
- On constrained machines, remove unnecessary UI overlays and avoid heavy background effects.
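
One way to run the re-rendering check is to count renders in a sliding time window. The sketch below assumes a hypothetical `createRenderMonitor` helper (not a Zoom or React API), and the limit and window size are values you choose.

```typescript
// Hypothetical helper: the returned function records one render per call and
// returns true when more than `limit` renders fall within the last `windowMs`.
function createRenderMonitor(
  limit: number,
  windowMs: number,
  now: () => number = Date.now, // injectable clock for testing
): () => boolean {
  let timestamps: number[] = [];
  return () => {
    const current = now();
    // Drop renders that have aged out of the window, then record this one.
    timestamps = timestamps.filter((t) => current - t < windowMs);
    timestamps.push(current);
    return timestamps.length > limit;
  };
}
```

In React, create the monitor once at module scope and call it from a `useEffect` with no dependency array in the component that wraps the Zoom root, so it runs after every render of that component. Log a warning when it returns `true`, and avoid setting state from that effect, which would itself cause a loop.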

