---
title: "Web: Joining Meeting Timeout / Browser Restriction"
---

# Web: Joining Meeting Timeout / Browser Restriction

Forum threads often report errors like:

- “Joining meeting timeout”
- “Your network connection has timed out”
- “Your organization has disabled access to Zoom from the browser”

## What to Ask (Quick)

- Which browser and OS (including versions) are they using?
- Are they behind a corporate proxy/VPN/firewall?
- Does the issue reproduce on a clean network (mobile hotspot)?
- Are any ad blockers/privacy tools enabled?
- Are they using Client View (CDN `ZoomMtg`) or Component View (npm `ZoomMtgEmbedded`)?
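
Some of these answers can be gathered from the affected page itself. A minimal sketch for the DevTools console, where `collectEnvironment` is a hypothetical helper (not part of the SDK) and view detection assumes the SDK object is exposed as a page global:

```javascript
// Hypothetical helper: summarize the page environment for a support report.
// `env` is the browser `window` (passed in so the function is easy to test).
function collectEnvironment(env) {
  // Assumption: the SDK object is a global. A bundled npm import usually is
  // not, so "unknown" means "ask the user", not "the SDK is missing".
  let view = "unknown";
  if (typeof env.ZoomMtg !== "undefined") {
    view = "Client View";
  } else if (typeof env.ZoomMtgEmbedded !== "undefined") {
    view = "Component View";
  }

  return {
    userAgent: env.navigator.userAgent, // browser and OS hints
    protocol: env.location.protocol, // "https:" or "http:"
    view,
  };
}

// Print the report only when running in a browser.
if (typeof window !== "undefined") {
  console.table(collectEnvironment(window));
}
```

The page generally cannot tell whether a proxy, VPN, or extension is involved, so those questions still have to be asked directly.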

## Common Root Causes

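- Network blocks: organization policy blocks WebSocket connections, media traffic, or Zoom domains
- A Content Security Policy (CSP) that blocks SDK resources, or a proxy that rewrites and breaks them
- Mixed content (an HTTPS page loading HTTP resources) or pages served without HTTPS in dev environments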
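
The CSP and mixed-content causes can be checked from the page. A minimal sketch, where `findMixedContent` is a hypothetical helper and treating loopback hosts as exempt is an assumption (browser behavior varies):

```javascript
// Assumption: loopback hosts are treated as trustworthy even over plain HTTP.
const LOOPBACK_HOSTS = new Set(["localhost", "127.0.0.1", "[::1]"]);

// Hypothetical helper: return the insecure resource URLs on an HTTPS page.
function findMixedContent(pageUrl, resourceUrls) {
  // Mixed content only applies when the page itself is served over HTTPS.
  if (new URL(pageUrl).protocol !== "https:") return [];

  return resourceUrls.filter((resourceUrl) => {
    const url = new URL(resourceUrl, pageUrl); // resolves relative URLs
    const insecure = url.protocol === "http:" || url.protocol === "ws:";
    return insecure && !LOOPBACK_HOSTS.has(url.hostname);
  });
}

if (typeof document !== "undefined") {
  // Log each CSP violation raised after this listener is registered.
  document.addEventListener("securitypolicyviolation", (event) => {
    console.warn("CSP violation:", event.effectiveDirective, event.blockedURI);
  });

  // Check the scripts, iframes, and stylesheets currently in the DOM.
  const selector = 'script[src], iframe[src], link[rel="stylesheet"][href]';
  const urls = [...document.querySelectorAll(selector)].map(
    (element) => element.src || element.href
  );
  console.log("Secure context:", window.isSecureContext);
  console.log("Mixed content:", findMixedContent(location.href, urls));
}
```

Violations raised before the listener is registered are missed, so attach it before the SDK loads or before retrying the join.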

## Practical Debug Steps

1. Retry from a different network (e.g. a mobile hotspot). If the join succeeds there, a policy block on the original network is the likely cause.
2. Disable ad blockers/privacy extensions for the site and retry.
3. In the DevTools Network tab, verify that the page and SDK assets load without 4xx/5xx responses.
4. In an enterprise environment, ask for the organization’s allowlist policy for Zoom web traffic.
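
Steps 3 and 4 can be combined by exporting the Network tab as a HAR file and grouping the failed requests by host. A minimal sketch, where `summarizeFailures` and the sample hosts are hypothetical, and status `0` is assumed to mark a request that never received a response:

```javascript
// Hypothetical helper: map each host to the status codes of its failed requests.
function summarizeFailures(har) {
  const failuresByHost = {};
  for (const { request, response } of har.log.entries) {
    // Assumption: status 0 means the request was blocked or got no response.
    const failed = response.status === 0 || response.status >= 400;
    if (!failed) continue;

    const host = new URL(request.url).host;
    if (!failuresByHost[host]) failuresByHost[host] = [];
    failuresByHost[host].push(response.status);
  }
  return failuresByHost;
}

// Hypothetical sample; in practice, pass JSON.parse() of the exported HAR file.
const sampleHar = {
  log: {
    entries: [
      { request: { url: "https://app.example.com/" }, response: { status: 200 } },
      { request: { url: "https://sdk.example.com/a.js" }, response: { status: 403 } },
      { request: { url: "wss://sdk.example.com/ws" }, response: { status: 0 } },
    ],
  },
};

console.log(JSON.stringify(summarizeFailures(sampleHar)));
// {"sdk.example.com":[403,0]}
```

Hosts that fail on the corporate network but not on the hotspot are the ones to compare against the allowlist policy. HAR files can contain cookies and tokens, so scrub them before sharing.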

