# Meeting SDK Web - Tracking ID

Use tracking IDs to recognize the same user across separate meeting sessions.

## Overview

A tracking ID is a string your application assigns to a user and passes when that user joins a meeting. It lets you match meeting participants to your own users for analytics and reporting.

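## Setting the Tracking ID

Pass the ID in the options object for `join`. Check the option name against the join options for your SDK version; the SDK documents a `customerKey` option for attaching your own identifier to a participant.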

### Component View

```javascript
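import ZoomMtgEmbedded from '@zoom/meetingsdk/embedded';

const client = ZoomMtgEmbedded.createClient();
// Assumes the page has an element with this (hypothetical) ID to render into
await client.init({ zoomAppRoot: document.getElementById('meetingSDKElement') });
await client.join({
  sdkKey: SDK_KEY,
  signature: signature,         // generate server-side
  meetingNumber: meetingNumber,
  password: passcode,           // hypothetical variable holding the meeting passcode
  userName: 'User Name',
  trackingId: 'your-tracking-id-here'
});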
```

### Client View

```javascript
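import { ZoomMtg } from '@zoom/meetingsdk';
ZoomMtg.preLoadWasm();
ZoomMtg.prepareWebSDK();
ZoomMtg.init({
  leaveUrl: leaveUrl,             // hypothetical variable: page to load after leaving
  success: () => ZoomMtg.join({   // join only after init succeeds
    sdkKey: SDK_KEY,
    signature: signature,         // generate server-side
    meetingNumber: meetingNumber,
    passWord: passcode,           // hypothetical variable; note the capital W
    userName: 'User Name',
    trackingId: 'your-tracking-id-here'
  })
});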
```
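
If your app supports both views, one helper can build the join options so the tracking ID is never dropped. A minimal sketch: `buildJoinOptions`, its `view` values, and the `passcode` field are hypothetical names. It assumes Component View takes the passcode as `password` and Client View takes it as `passWord`.

```javascript
// Hypothetical helper: builds the options object passed to join().
// `view` is 'component' or 'client' (hypothetical values).
function buildJoinOptions(view, { passcode, trackingId, ...common }) {
  if (view !== 'component' && view !== 'client') {
    throw new Error(`Unknown view: ${view}`);
  }
  // Fail early instead of joining without an identifier
  if (!trackingId) {
    throw new Error('trackingId is required');
  }
  // Assumption: the two views spell the passcode option differently
  const passcodeKey = view === 'client' ? 'passWord' : 'password';
  return { ...common, [passcodeKey]: passcode, trackingId };
}

const joinOptions = buildJoinOptions('client', {
  sdkKey: 'SDK_KEY',
  signature: 'signature',
  meetingNumber: '123456789', // placeholder value
  userName: 'User Name',
  passcode: 'passcode',
  trackingId: 'your-tracking-id-here'
});
```

Pass the result to `client.join(...)` or `ZoomMtg.join(...)`, matching the view you built it for.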

## Use Cases

- Analytics and reporting on meeting attendance
- Identifying the same user across meetings
- Linking meeting participants to records in your user database
- Conversion tracking

## Tracking ID in Reports

Tracking IDs appear in:
- Meeting participant reports
- Dashboard analytics
- Webhook payloads
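
To use these sources for analytics, map each tracking ID back to a user in your database. A minimal sketch that counts distinct meetings per user, assuming you have already normalized report rows or webhook events into `{ trackingId, meetingId }` records. That record shape and `countMeetingsByUser` are hypothetical; Zoom's own field names may differ.

```javascript
// Hypothetical helper: counts distinct meetings attended per user.
// Assumption: records are already normalized to { trackingId, meetingId }.
function countMeetingsByUser(records, userIdByTrackingId) {
  const meetingsByUser = new Map();
  for (const { trackingId, meetingId } of records) {
    const userId = userIdByTrackingId.get(trackingId);
    if (userId === undefined) continue; // skip participants we cannot match
    if (!meetingsByUser.has(userId)) meetingsByUser.set(userId, new Set());
    meetingsByUser.get(userId).add(meetingId); // a Set ignores rejoins
  }
  return new Map([...meetingsByUser].map(([id, meetings]) => [id, meetings.size]));
}

// Placeholder data for illustration
const counts = countMeetingsByUser(
  [
    { trackingId: 'trk-a', meetingId: 'm1' },
    { trackingId: 'trk-a', meetingId: 'm1' }, // rejoin of the same meeting
    { trackingId: 'trk-a', meetingId: 'm2' },
    { trackingId: 'trk-x', meetingId: 'm1' }  // unknown tracking ID
  ],
  new Map([['trk-a', 'user-1']])
);
console.log(counts.get('user-1')); // 2
```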

## Best Practices

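1. Use the same ID for a given user in every session, so records can be joined across meetings
2. Don't include sensitive data (such as names or email addresses) in tracking IDs, since they appear in reports and webhook payloads
3. Document your tracking ID schema, so anyone reading a report can interpret the values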
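
One way to follow all three practices is to derive the ID from your internal user ID with an HMAC-SHA256, so it is stable but opaque. A minimal Node.js sketch: `makeTrackingId`, the `v1_` prefix, and the 24-character length are hypothetical choices, so check them against any length or character limits the SDK enforces.

```javascript
const { createHmac } = require('node:crypto');

// Hypothetical schema: "v1_" followed by 24 hex characters
const SCHEMA_PREFIX = 'v1_';

// Hypothetical helper: run server-side so the secret never reaches the browser
function makeTrackingId(userId, secret) {
  const digest = createHmac('sha256', secret).update(String(userId)).digest('hex');
  // Same userId and secret always give the same ID; the userId itself is not included
  return SCHEMA_PREFIX + digest.slice(0, 24);
}

// Placeholder inputs; load a real secret from your secret store
const trackingId = makeTrackingId('user-1', 'example-secret');
```

An HMAC is used instead of a plain hash so that someone without the secret cannot recompute IDs from guessed user IDs. Store the mapping from tracking ID to user, because the ID cannot be decoded, and bump the version prefix if you rotate the secret.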

## Resources

- **Meeting SDK Web docs**: https://developers.zoom.us/docs/meeting-sdk/web/
