# Meeting SDK - Web

Embed Zoom meetings in web applications.

## Overview

The Zoom Meeting SDK for Web embeds the full Zoom meeting experience in your web application. It offers two view options: Component View and Client View.

## Forum-Derived Hotspots

- SharedArrayBuffer / gallery view: [sharedarraybuffer-gallery-view.md](sharedarraybuffer-gallery-view.md)
- Joining meeting timeout / browser restriction: [web-timeout-browser-restriction.md](web-timeout-browser-restriction.md)
- Performance/CPU guidance: [web-performance-cpu.md](web-performance-cpu.md)
- Component View UI customization: [component-view-ui-customization.md](component-view-ui-customization.md)
- Component View breakout rooms: [component-view-breakout-rooms.md](component-view-breakout-rooms.md)

## Prerequisites

- Meeting SDK credentials from [Marketplace](https://marketplace.zoom.us/) (sign-in required)
- SDK Key and SDK Secret (keep the secret on your backend; never ship it to the browser)
- Modern browser (Chrome, Firefox, Safari, Edge)

## View Options

| View | Description | Use Case |
|------|-------------|----------|
| **Component View** | Flexible, embeddable UI components | Custom layouts, React/Vue integration |
| **Client View** | Full-page Zoom meeting experience | Quick integration, standard Zoom UI |

## Implementation Approaches

| Approach | Technology | Port | View | Best For |
|----------|-----------|------|------|----------|
| **Components** | React + TypeScript + Vite | 3000 | Component | Modern, flexible integration |
| **Local** | React + Webpack + NPM | 9999 | Client | Traditional npm-based setup |
| **CDN** | Vanilla JS + CDN | 9999 | Client | Simple, no build tools |

## Installation

### Component View (Recommended)

```bash
npm install @zoom/meetingsdk
```

### Client View (CDN)

```html
<script src="https://source.zoom.us/3.1.6/lib/vendor/react.min.js"></script>
<script src="https://source.zoom.us/3.1.6/lib/vendor/react-dom.min.js"></script>
<script src="https://source.zoom.us/3.1.6/lib/vendor/redux.min.js"></script>
<script src="https://source.zoom.us/3.1.6/lib/vendor/redux-thunk.min.js"></script>
<script src="https://source.zoom.us/3.1.6/lib/vendor/lodash.min.js"></script>
<script src="https://source.zoom.us/3.1.6/zoom-meeting-3.1.6.min.js"></script>
```

> **Note:** The CDN scripts above expose the `ZoomMtg` global (Client View). For `ZoomMtgEmbedded` (Component View), use the npm package.

### Auth Endpoint (Required)

Joining a meeting requires a signature generated by an authentication backend, which keeps the SDK Secret out of the browser. To run Zoom's sample backend locally:

```bash
# Clone Zoom's auth endpoint sample
git clone https://github.com/zoom/meetingsdk-auth-endpoint-sample --depth 1
cd meetingsdk-auth-endpoint-sample
cp .env.example .env
# Edit .env with your SDK credentials
npm install && npm run start
```
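
Once the endpoint is running, the browser has to request a signature before it joins. The following is a minimal sketch of that request. The helper name `fetchSignature`, the JSON request body (`meetingNumber`, `role`), the `signature` field in the reply, and the role values are assumptions, so check them against the sample's README.

```javascript
// Hypothetical helper: requests a join signature from your auth endpoint.
// Assumed contract: POST { meetingNumber, role } and receive { signature }.
// Assumed roles: 0 = participant, 1 = host.
async function fetchSignature(endpoint, meetingNumber, role = 0, fetchImpl = fetch) {
  const response = await fetchImpl(endpoint, {
    method: 'POST',
    headers: { 'Content-Type': 'application/json' },
    body: JSON.stringify({ meetingNumber, role }),
  });

  // fetch() does not reject on HTTP error statuses, so check explicitly
  if (!response.ok) {
    throw new Error(`Auth endpoint returned HTTP ${response.status}`);
  }

  const { signature } = await response.json();
  if (!signature) {
    throw new Error('Auth endpoint response did not include a signature');
  }
  return signature;
}
```

Pass the returned value as `signature` when joining. The `fetchImpl` parameter exists only so the helper can be tested without a network.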

## Quick Start (Component View)

```javascript
import ZoomMtgEmbedded from '@zoom/meetingsdk/embedded';

const client = ZoomMtgEmbedded.createClient();

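// The page must contain an element with id="meetingSDKElement"
await client.init({
  zoomAppRoot: document.getElementById('meetingSDKElement'),
  language: 'en-US',
});

// SDK_KEY, signature, meetingNumber, and password are supplied by your app
await client.join({
  sdkKey: SDK_KEY,
  signature: signature, // From auth endpoint
  meetingNumber: meetingNumber,
  userName: 'User',
  password: password,
});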
```

## WebRTC Optimizations

The Meeting SDK for Web uses WebRTC for real-time communication, with optimizations for:
- HD video (720p/1080p)
- Low-latency audio
- Adaptive bitrate

### Codec Support

- H.264 for video
- VP8 as fallback
- Opus for audio
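
When debugging video problems, it can help to see which of these codecs the browser reports. This sketch applies the preference order listed above (H.264, then VP8) to the result of the standard `RTCRtpReceiver.getCapabilities('video')` call. The helper name `findVideoCodec` is hypothetical, and the result is only a diagnostic hint; it does not show which codec the SDK actually negotiates.

```javascript
// Hypothetical diagnostic helper: returns the first preferred codec the browser lists.
// `capabilities` has the shape returned by RTCRtpReceiver.getCapabilities('video'),
// which may be null.
function findVideoCodec(capabilities) {
  // Normalize case so 'video/H264' matches the lowercase preference list
  const available = new Set(
    (capabilities?.codecs ?? []).map((codec) => codec.mimeType.toLowerCase())
  );
  const preference = ['video/h264', 'video/vp8'];
  return preference.find((mimeType) => available.has(mimeType)) ?? null;
}
```

In the browser console, call `findVideoCodec(RTCRtpReceiver.getCapabilities('video'))`; a `null` result means neither codec was reported.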

## HD Video

### Check System Requirements

```javascript
// Check browser compatibility
const compatibility = client.checkSystemRequirements();
console.log('Video supported:', compatibility.video);
console.log('Audio supported:', compatibility.audio);
console.log('Screen share supported:', compatibility.screen);
```

### Check SharedArrayBuffer (Required for HD)

```javascript
// SharedArrayBuffer is REQUIRED for 720p, gallery view, virtual background
const sabAvailable = typeof SharedArrayBuffer === 'function';

if (!sabAvailable) {
  console.warn('HD features require SharedArrayBuffer');
  console.warn('Enable COOP/COEP headers on your server');
}
```

### Enable HD in Init

```javascript
await client.init({
  zoomAppRoot: document.getElementById('meetingSDKElement'),
  language: 'en-US',
  
  // Enable 720p (default true for SDK >= 2.8.0)
  enableHD: true,
  
  // Enable 1080p for webinar attendees (SDK >= 2.9.0)
  enableFullHD: true,
});
```
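
Rather than hard-coding both flags, you can derive them from the compatibility and `SharedArrayBuffer` checks. This is a minimal sketch: the helper name `hdOptions` and its `webinarAttendee` option are hypothetical, and it assumes the compatibility result is available before `init()` is called.

```javascript
// Hypothetical helper: builds the HD flags from the earlier checks.
// `compatibility` is the result of client.checkSystemRequirements().
function hdOptions(compatibility, sabAvailable, { webinarAttendee = false } = {}) {
  // 720p needs both video support and SharedArrayBuffer
  const enableHD = Boolean(compatibility.video) && sabAvailable;

  // Assumption: request 1080p only for webinar attendees who also qualify for 720p
  const enableFullHD = enableHD && webinarAttendee;

  return { enableHD, enableFullHD };
}
```

Spread the result into the init options, for example `...hdOptions(compatibility, sabAvailable)`.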

### HD Requirements

To enable 720p:
1. Contact Zoom Support to enable it on your account
2. Enable "Group HD" in Zoom profile settings
3. Make SharedArrayBuffer available (COOP/COEP headers)
4. Ensure a stable internet connection and low CPU usage

**Resolution tiers:**
- 1:1 calls: Up to 1080p
- Small groups (2-4): Up to 720p
- Larger meetings: Adaptive

**Key limitation:** If a 3rd participant turns video on, quality reverts to standard definition.
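
These requirements can be turned into a troubleshooting checklist. The sketch below lists what is blocking 720p. The helper `hdBlockers` and all of its input names are hypothetical: your app would have to supply those values itself. Network and CPU conditions are left out.

```javascript
// Hypothetical helper: lists the unmet 720p requirements.
// All inputs are assumed to be tracked by your app, not read from the SDK.
function hdBlockers({ accountEnabled, groupHdEnabled, sabAvailable, participantsWithVideo }) {
  const blockers = [];
  if (!accountEnabled) blockers.push('720p is not enabled on the account');
  if (!groupHdEnabled) blockers.push('"Group HD" is off in profile settings');
  if (!sabAvailable) blockers.push('SharedArrayBuffer is unavailable');

  // A third active video drops the meeting to standard definition
  if (participantsWithVideo > 2) blockers.push('More than two participants have video on');

  return blockers;
}
```

An empty array means these conditions are met; it does not guarantee that the meeting renders in HD.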

## SharedArrayBuffer

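Browsers generally expose `SharedArrayBuffer` only on cross-origin isolated pages served from a secure context (HTTPS or localhost). To opt in, send these response headers with the page that hosts the SDK: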

```
Cross-Origin-Opener-Policy: same-origin
Cross-Origin-Embedder-Policy: require-corp
```
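
One way to send these headers is a small middleware. This sketch assumes a Node.js server that accepts Express-style `(req, res, next)` handlers; the name `crossOriginIsolation` is hypothetical.

```javascript
// Hypothetical middleware (assumes an Express-style (req, res, next) signature).
// Adds the COOP/COEP headers to every response that passes through it.
function crossOriginIsolation(req, res, next) {
  res.setHeader('Cross-Origin-Opener-Policy', 'same-origin');
  res.setHeader('Cross-Origin-Embedder-Policy', 'require-corp');
  next();
}
```

Register it ahead of your static file handler, for example `app.use(crossOriginIsolation)`, then confirm that `window.crossOriginIsolated` is `true` in the browser. With `require-corp`, cross-origin subresources must opt in through CORS or `Cross-Origin-Resource-Policy`, or the browser blocks them.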

## Event Handling

### Component View Events

```javascript
client.on('connection-change', (payload) => {
  console.log('Connection state:', payload.state);
});

client.on('user-added', (payload) => {
  console.log('User joined:', payload);
});

client.on('user-removed', (payload) => {
  console.log('User left:', payload);
});
```
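
A common use of `user-added` and `user-removed` is keeping a participant list in sync. This is a minimal sketch. The helper `trackRoster` is hypothetical. Each payload is an array of participants, each with a `userId` field.

```javascript
// Hypothetical helper: keeps a Map of participants keyed by userId.
// Each payload is an array of participant objects with a userId.
function trackRoster(client) {
  const roster = new Map();

  client.on('user-added', (payload) => {
    for (const user of payload) roster.set(user.userId, user);
  });

  client.on('user-removed', (payload) => {
    for (const user of payload) roster.delete(user.userId);
  });

  return roster;
}
```

Call it before `client.join()` so that early events are not missed.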

### Client View In-Meeting Listeners

```javascript
// User events
ZoomMtg.inMeetingServiceListener('onUserJoin', (data) => {
  console.log('User joined:', data);
});

ZoomMtg.inMeetingServiceListener('onUserLeave', (data) => {
  console.log('User left:', data);
});

// Waiting room
ZoomMtg.inMeetingServiceListener('onUserIsInWaitingRoom', (data) => {
  console.log('User in waiting room:', data);
});

// Meeting status changes
ZoomMtg.inMeetingServiceListener('onMeetingStatus', (data) => {
  console.log('Meeting status:', data);
});
```

## Common Tasks

### Join Meeting

```javascript
await client.join({
  sdkKey: SDK_KEY,
  signature: signature,
  meetingNumber: meetingNumber,
  userName: 'User',
  // Add `password` if the meeting has a passcode
});
```

### Leave Meeting

```javascript
await client.leaveMeeting();
```

## Client View Full Example

```javascript
import { ZoomMtg } from '@zoom/meetingsdk';

// Check system requirements
console.log(ZoomMtg.checkSystemRequirements());

// Preload WebAssembly for faster init
ZoomMtg.preLoadWasm();
ZoomMtg.prepareWebSDK();

// Initialize and join
ZoomMtg.init({
  leaveUrl: '/meeting-ended',
  disableCORP: !window.crossOriginIsolated, // Disable if no COOP/COEP
  success: () => {
    ZoomMtg.join({
      meetingNumber: '123456789',
      userName: 'User Name',
      signature: signature, // From auth endpoint
      userEmail: 'user@example.com',
      passWord: 'meeting-password', // Capital W in Client View; Component View uses `password`
      success: (res) => {
        console.log('Joined meeting');
        ZoomMtg.getAttendeeslist({});
        ZoomMtg.getCurrentUser({
          success: (res) => console.log('Current user:', res.result.currentUser)
        });
      },
      error: (err) => console.error('Join error:', err)
    });
  },
  error: (err) => console.error('Init error:', err)
});
```
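
Client View reports results through `success` and `error` callbacks, which nest quickly. A thin Promise wrapper lets you write the same flow with `await`. This sketch assumes only the callback pattern shown above; `callZoom` and `initAndJoin` are hypothetical names, not SDK functions.

```javascript
// Hypothetical helper: wraps a callback-style method in a Promise.
// Assumption: the method takes one options object with success/error callbacks.
function callZoom(sdk, method, options = {}) {
  return new Promise((resolve, reject) => {
    // Call as sdk[method](...) so `this` stays bound to the SDK object
    sdk[method]({ ...options, success: resolve, error: reject });
  });
}

// Hypothetical helper: join runs only after init succeeds.
async function initAndJoin(sdk, initOptions, joinOptions) {
  await callZoom(sdk, 'init', initOptions);
  return callZoom(sdk, 'join', joinOptions);
}
```

With this wrapper, `await initAndJoin(ZoomMtg, initOptions, joinOptions)` inside one `try`/`catch` handles both init and join errors.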

## China CDN

For users in China, use the China-specific CDN:

```javascript
// Call before preLoadWasm(); replace {VERSION} with your SDK version
ZoomMtg.setZoomJSLib('https://jssdk.zoomus.cn/{VERSION}/lib', '/av');
```

## Zoom for Government (ZFG)

For government applications, apply for SDK credentials at [ZFG Marketplace](https://marketplace.zoomgov.com/).

### Option 1: ZFG-specific NPM Package

```json
{
  "dependencies": {
    "@zoom/meetingsdk": "3.11.2-zfg"
  }
}
```

### Option 2: Configure ZFG Endpoints

**Client View:**
```javascript
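// Call before preLoadWasm(); replace {VERSION} with your SDK version
ZoomMtg.setZoomJSLib('https://source.zoomgov.com/{VERSION}/lib', '/av');
ZoomMtg.init({
  webEndpoint: 'www.zoomgov.com',
  // Plus your usual options (leaveUrl, success, error)
});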
```

**Component View:**
```javascript
const client = ZoomMtgEmbedded.createClient();
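await client.init({
  zoomAppRoot: document.getElementById('meetingSDKElement'),
  // Replace {VERSION} with your SDK version
  assetPath: 'https://source.zoomgov.com/{VERSION}/lib/av',
  webEndpoint: 'www.zoomgov.com',
});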
```
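
If one build serves several regions, the hosts used on this page can be kept in a single lookup that also fills in `{VERSION}`. This is a sketch: the helper `regionConfig` and its region keys are hypothetical.

```javascript
// Hypothetical lookup; hosts are the ones listed on this page.
const REGIONS = {
  global: { host: 'source.zoom.us' },
  china: { host: 'jssdk.zoomus.cn' },
  gov: { host: 'source.zoomgov.com', webEndpoint: 'www.zoomgov.com' },
};

// Hypothetical helper: builds the paths for a region and SDK version.
function regionConfig(region, version) {
  const entry = REGIONS[region];
  if (!entry) throw new Error(`Unknown region: ${region}`);

  const jsLib = `https://${entry.host}/${version}/lib`;
  return {
    jsLib, // First argument to ZoomMtg.setZoomJSLib (Client View)
    assetPath: region === 'gov' ? `${jsLib}/av` : undefined, // Component View; undefined outside ZFG
    webEndpoint: entry.webEndpoint, // undefined outside ZFG
  };
}
```

For Client View, pass `jsLib` to `ZoomMtg.setZoomJSLib(jsLib, '/av')`, and set `webEndpoint` in the init options only when it is defined.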

## Resources

- **Official docs**: https://developers.zoom.us/docs/meeting-sdk/web/
- **Component View sample**: https://github.com/zoom/meetingsdk-web-sample
- **Client View sample**: https://github.com/zoom/meetingsdk-sample-signature-node.js
