# Common Issues - Zoom Meeting SDK Web

Quick diagnostics and solutions for the most common issues.

## Quick Diagnostic Workflow

```
1. Check browser console for errors
2. Verify signature is valid and not expired
3. Check COOP/COEP headers for HD features
4. Verify SDK version is supported
5. Test in Chrome/Edge first (most compatible)
```

## Initialization Issues

### "Meeting not initialized" (Error 2)

**Symptom**: The SDK throws an error when you try to join.

**Cause**: `join()` called before `init()` completed.

**Solution**:
```javascript
// WRONG
ZoomMtg.init({ leaveUrl: '...' });
ZoomMtg.join({ ... }); // Too early!

// CORRECT
ZoomMtg.init({
  leaveUrl: '...',
  success: () => {
    ZoomMtg.join({ ... }); // Wait for success callback
  }
});
```

### SDK Not Loading (CDN)

**Symptom**: `ZoomMtg is not defined`

**Cause**: Scripts not loaded in correct order.

**Solution**:
```html
<!-- Load in this exact order; replace {VERSION} with the same SDK version in every URL -->
<script src="https://source.zoom.us/{VERSION}/lib/vendor/react.min.js"></script>
<script src="https://source.zoom.us/{VERSION}/lib/vendor/react-dom.min.js"></script>
<script src="https://source.zoom.us/{VERSION}/lib/vendor/redux.min.js"></script>
<script src="https://source.zoom.us/{VERSION}/lib/vendor/redux-thunk.min.js"></script>
<script src="https://source.zoom.us/{VERSION}/lib/vendor/lodash.min.js"></script>
<script src="https://source.zoom.us/zoom-meeting-{VERSION}.min.js"></script>
```
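
If the scripts are injected at runtime instead of written as static tags, order still matters, and dynamically inserted scripts are async by default. A minimal sketch, reusing the URL pattern above; the helper name `loadZoomScripts` and its `doc` parameter are hypothetical:

```javascript
// Hypothetical helper: injects the CDN scripts so they execute in the listed order.
// `doc` defaults to the browser document and is a parameter only to ease testing.
function loadZoomScripts(version, doc = document) {
  const vendor = ['react', 'react-dom', 'redux', 'redux-thunk', 'lodash'];
  const urls = [
    ...vendor.map((name) => `https://source.zoom.us/${version}/lib/vendor/${name}.min.js`),
    `https://source.zoom.us/zoom-meeting-${version}.min.js`,
  ];

  return Promise.all(
    urls.map(
      (src) =>
        new Promise((resolve, reject) => {
          const script = doc.createElement('script');
          script.src = src;
          script.async = false; // Execute in insertion order, not download order
          script.onload = () => resolve(src);
          script.onerror = () => reject(new Error(`Failed to load ${src}`));
          doc.head.appendChild(script);
        })
    )
  );
}
```

Touch `ZoomMtg` only after the returned promise resolves.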

### Language Loading Timeout

**Symptom**: SDK hangs or UI shows wrong language.

**Cause**: `init()` called before language loaded.

**Solution**:
```javascript
ZoomMtg.i18n.load('en-US');
ZoomMtg.i18n.onLoad(() => {
  // ONLY init after language is loaded
  ZoomMtg.init({ ... });
});
```
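
The two ordering rules in this section (language before `init()`, `init()` before `join()`) can be enforced in one place. A minimal sketch, assuming `init()` and `join()` accept an `error` callback alongside `success`; `startClientView` is a hypothetical name and `sdk` stands in for `ZoomMtg`:

```javascript
// Hypothetical helper: runs load language -> init -> join, strictly in sequence.
function startClientView(sdk, initOptions, joinOptions, lang = 'en-US') {
  return new Promise((resolve, reject) => {
    sdk.i18n.load(lang);
    sdk.i18n.onLoad(() => {
      sdk.init({
        ...initOptions,
        // join() only runs once init() reports success
        success: () => sdk.join({ ...joinOptions, success: resolve, error: reject }),
        // Assumption: an `error` callback is supported on both calls
        error: reject,
      });
    });
  });
}
```

Calling `await startClientView(ZoomMtg, initOptions, joinOptions)` then gives a single place to catch failures from either step.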

## Authentication Issues

### "Signature is invalid" (Error 3712)

**Symptom**: Join fails with signature error.

**Causes & Solutions**:

1. **Wrong SDK Secret**
   - Verify it in Zoom Marketplace > App > App Credentials

2. **Signature expired**
   - Check the signature expiration (default 2 hours)
   - Regenerate the signature if needed

3. **Missing appKey prefix (v5.0.0+)**
   ```javascript
   // WRONG (pre-5.0 format)
   signature: "eyJhbGc..."
   
   // CORRECT (5.0+ format)
   signature: "appKey:sdkKey.eyJhbGc..."
   ```

4. **Wrong algorithm**
   ```javascript
   const jwt = require('jsonwebtoken');
   // MUST use HS256
   const signature = jwt.sign(payload, secret, { algorithm: 'HS256' });
   ```
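
The secret, expiration, and algorithm causes can be checked locally before involving the SDK. A minimal server-side sketch, assuming `token` is the three-part JWT and that expiry is stored in the standard `exp` claim (in seconds); `checkSignature` is a hypothetical helper, not part of the SDK:

```javascript
const { createHmac } = require('crypto');

// Hypothetical diagnostic: returns a list of problems found in a JWT signature.
function checkSignature(token, secret, nowSec = Math.floor(Date.now() / 1000)) {
  const [headerPart, payloadPart, sigPart] = token.split('.');
  const decode = (part) => JSON.parse(Buffer.from(part, 'base64url').toString('utf8'));
  const problems = [];

  if (decode(headerPart).alg !== 'HS256') {
    problems.push('wrong algorithm');
  } else {
    // Recompute the HMAC-SHA256 and compare it with the token's third part
    const expected = createHmac('sha256', secret)
      .update(`${headerPart}.${payloadPart}`)
      .digest('base64url');
    if (expected !== sigPart) problems.push('wrong secret');
  }

  // Assumption: expiry is the standard `exp` claim, in seconds since the epoch
  const { exp } = decode(payloadPart);
  if (typeof exp !== 'number' || exp <= nowSec) problems.push('expired or missing exp');

  return problems;
}
```

Run this on the server only, since it needs the SDK Secret. An empty result rules out these three causes but does not guarantee that Zoom will accept the token.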

### "API Key is invalid" (Error 3704)

**Symptom**: SDK Key rejected.

**Causes**:
1. Typo in SDK Key
2. SDK Key from different app type
3. SDK Key not activated

**Solution**: Verify SDK Key in Zoom Marketplace matches exactly.

### "SDK Key is disabled" (Error 3710)

**Symptom**: Previously working key now fails.

**Cause**: App deactivated in Marketplace.

**Solution**:
1. Go to Zoom Marketplace > Manage > Your Apps
2. Re-enable the app or create a new one

## Join Issues

### "passWord" vs "password" Typo

**Symptom**: Join fails with a password error even though the password is correct.

**Cause**: Client View and Component View spell the `join()` parameter differently.

**Solution**:
```javascript
// Client View - capital W
ZoomMtg.join({
  passWord: 'meeting123',  // Capital W!
});

// Component View - lowercase
client.join({
  password: 'meeting123',  // lowercase!
});
```
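
Apps that support both views can hide the spelling difference behind one function. A minimal sketch; the name `toJoinOptions` and the `'client'` / `'component'` labels are hypothetical:

```javascript
// Hypothetical helper: puts the password under the key each view expects.
function toJoinOptions(view, { password, ...rest }) {
  if (view === 'client') return { ...rest, passWord: password }; // Capital W
  if (view === 'component') return { ...rest, password }; // Lowercase
  throw new Error(`Unknown view: ${view}`);
}
```

For example, `ZoomMtg.join(toJoinOptions('client', options))` or `client.join(toJoinOptions('component', options))`.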

### "Meeting does not exist" (Error 3001/3610)

**Symptom**: Valid meeting number rejected.

**Causes & Solutions**:

1. **Wrong meeting number**
   - Check for typos
   - Use the 9-11 digit number, not Meeting ID from API
   
2. **Meeting deleted or expired**
   - Create new meeting
   
3. **Meeting not started yet**
   - Wait for host or enable "join before host"
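
Formatting mistakes in the meeting number are cheap to catch before calling `join()`. A minimal sketch, assuming users may paste the number with spaces or hyphens; `normalizeMeetingNumber` is a hypothetical helper:

```javascript
// Hypothetical helper: strips separators and enforces the 9-11 digit format.
function normalizeMeetingNumber(input) {
  // Assumption: spaces and hyphens are the only separators worth tolerating
  const digits = String(input).replace(/[\s-]/g, '');
  if (!/^\d{9,11}$/.test(digits)) {
    throw new Error(`Not a 9-11 digit meeting number: ${input}`);
  }
  return digits;
}
```

This validates the format only; it cannot tell whether the meeting still exists or has started.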

### "Wrong meeting password" (Error 3004)

**Symptom**: Correct password rejected.

**Causes**:
1. Space/encoding issues in password
2. Password changed after you got it
3. Using URL-encoded password directly

**Solution**:
```javascript
// Extract the password from the invite link; searchParams.get() URL-decodes it
const url = new URL(inviteLink);
const password = url.searchParams.get('pwd');
```

### "Another meeting running" (Error 3005)

**Symptom**: Can't join new meeting.

**Cause**: User already in another SDK meeting instance.

**Solution**:
```javascript
// Leave current meeting first
ZoomMtg.leaveMeeting({});
// Then join new meeting
```

## HD Video Issues

### No HD Video / Low Quality

**Symptom**: Video stuck at low resolution.

**Cause**: SharedArrayBuffer not available.

**Diagnostic**:
```javascript
console.log('Cross-origin isolated:', window.crossOriginIsolated);
console.log('SharedArrayBuffer:', typeof SharedArrayBuffer === 'function');
```

**Solution**: Add COOP/COEP headers:
```
Cross-Origin-Opener-Policy: same-origin
Cross-Origin-Embedder-Policy: require-corp
```
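
How the headers are set depends on the hosting setup. A minimal sketch using Node's built-in `http` module; the wrapper name `withIsolationHeaders` and the placeholder page are hypothetical:

```javascript
const http = require('http');

// Hypothetical wrapper: adds COOP/COEP headers to every response.
function withIsolationHeaders(handler) {
  return (req, res) => {
    res.setHeader('Cross-Origin-Opener-Policy', 'same-origin');
    res.setHeader('Cross-Origin-Embedder-Policy', 'require-corp');
    handler(req, res);
  };
}

// Placeholder handler standing in for the page that hosts the SDK
const server = http.createServer(
  withIsolationHeaders((req, res) => {
    res.setHeader('Content-Type', 'text/html');
    res.end('<h1>Meeting page</h1>');
  })
);
```

Start it with `server.listen(port)`. The page must also be served from a secure context (HTTPS or `localhost`), and `require-corp` blocks cross-origin resources that do not opt in through CORS or `Cross-Origin-Resource-Policy`.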

See [concepts/sharedarraybuffer.md](../concepts/sharedarraybuffer.md) for details.

### Virtual Background Not Working

**Symptom**: Virtual background option missing or grayed out.

**Causes**:
1. SharedArrayBuffer not available
2. Browser not supported (Safari, iOS, Android)
3. Hardware limitations

**Solution**:
```javascript
// Check support first
ZoomMtg.isSupportVirtualBackground({
  success: (data) => {
    if (data.result.isSupport) {
      // VB supported
    } else {
      console.log('VB not supported:', data.result.reason);
    }
  }
});
```

## Event Listener Issues

### Callbacks Not Firing

**Symptom**: `inMeetingServiceListener` events never trigger.

**Causes & Solutions**:

1. **Registered too late**
   ```javascript
   // Can be registered before or after init(), but the SDK must be loaded
   // and the listener must be in place before the event fires
   ZoomMtg.inMeetingServiceListener('onUserJoin', callback);
   ```

2. **Wrong event name**
   ```javascript
   // Event names are case-sensitive
   'onUserJoin'  // Correct
   'OnUserJoin'  // Wrong
   'on-user-join' // Wrong
   ```

3. **Meeting not fully joined**
   ```javascript
   // Wait for join success before expecting events
   ZoomMtg.join({
     success: () => {
       // Now events will fire
     }
   });
   ```

### Component View Events Not Firing

**Symptom**: `client.on()` callbacks never trigger.

**Solution**:
```javascript
// Component View uses different event names
client.on('connection-change', callback);  // Not 'onMeetingStatus'
client.on('user-added', callback);          // Not 'onUserJoin'
client.on('user-removed', callback);        // Not 'onUserLeave'
```
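
Code shared between the two views can translate names through a lookup table. A minimal sketch covering only the three pairs above; `subscribe` and the view labels are hypothetical, and `sdk` stands in for `ZoomMtg` or `client`:

```javascript
// Client View event name -> Component View event name
const COMPONENT_EVENT_NAMES = {
  onMeetingStatus: 'connection-change',
  onUserJoin: 'user-added',
  onUserLeave: 'user-removed',
};

// Hypothetical helper: callers always pass the Client View event name.
function subscribe(view, sdk, clientEventName, callback) {
  if (view === 'client') {
    sdk.inMeetingServiceListener(clientEventName, callback);
    return;
  }
  const componentName = COMPONENT_EVENT_NAMES[clientEventName];
  // Fail loudly instead of registering a listener that never fires
  if (!componentName) throw new Error(`No Component View mapping for ${clientEventName}`);
  sdk.on(componentName, callback);
}
```

Only the names are mapped here; the payloads passed to the callback may differ between views.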

## Browser-Specific Issues

### Safari Screen Share Not Working

**Symptom**: Screen share option missing on Safari.

**Cause**: Requires Safari 17+ with macOS Sonoma for Client View.

**Solution**:
- Use Component View (works with earlier Safari versions)
- Or instruct users to switch to Chrome/Edge

### Firefox WebRTC Issues

**Symptom**: Video issues on Firefox.

**Cause**: Firefox uses a different WebRTC implementation than Chrome and Edge.

**Solution**: Test in Chrome first, then adapt for Firefox.

### Mobile Browser Limitations

**Symptom**: Features missing on mobile.

**Reality**: These features are NOT supported on mobile browsers:
- Screen share (send)
- Virtual backgrounds
- Whiteboard editing
- Remote control

**Solution**: Detect mobile and adjust UI accordingly:
```javascript
const isMobile = /iPhone|iPad|iPod|Android/i.test(navigator.userAgent);
if (isMobile) {
  // Hide unsupported feature buttons
}
```
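
The regex alone can miss recent iPads, because Safari on iPadOS reports a desktop `Macintosh` user agent by default. A minimal sketch that adds a touch-point heuristic and filters out the features listed above; the function names and feature IDs are hypothetical:

```javascript
// Hypothetical IDs for the features listed as unsupported on mobile
const DESKTOP_ONLY = new Set([
  'screen-share-send',
  'virtual-background',
  'whiteboard-edit',
  'remote-control',
]);

function isMobileBrowser({ userAgent, maxTouchPoints = 0 }) {
  if (/iPhone|iPad|iPod|Android/i.test(userAgent)) return true;
  // Heuristic (assumption): a "Macintosh" with multi-touch is treated as an iPad
  return /Macintosh/.test(userAgent) && maxTouchPoints > 1;
}

// Returns only the features whose buttons should be shown on this device
function visibleFeatures(features, nav) {
  return isMobileBrowser(nav) ? features.filter((f) => !DESKTOP_ONLY.has(f)) : features;
}
```

In the browser, pass `navigator` as the `nav` argument.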

## CORS Issues

### "Blocked by CORS policy"

**Symptom**: SDK resources blocked.

**Solution 1**: Use helper.html
```javascript
ZoomMtg.init({
  helper: './helper.html',
  // ...
});
```

**Solution 2**: Configure CSP headers (wrapped here for readability; send the value on a single line)
```
Content-Security-Policy:
  script-src 'self' 'unsafe-inline' 'unsafe-eval' https://zoom.us *.zoom.us blob:;
  connect-src 'self' https://zoom.us https://*.zoom.us wss://*.zoom.us;
```
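
Building the policy from data keeps the directives readable while producing a one-line header value. A minimal sketch using the sources listed above; `buildCsp` is a hypothetical helper:

```javascript
// Hypothetical helper: serializes directives as "name a b; name c d".
function buildCsp(directives) {
  return Object.entries(directives)
    .map(([name, sources]) => `${name} ${sources.join(' ')}`)
    .join('; ');
}

// CSP keywords such as 'self' keep their single quotes inside the value
const csp = buildCsp({
  'script-src': ["'self'", "'unsafe-inline'", "'unsafe-eval'", 'https://zoom.us', '*.zoom.us', 'blob:'],
  'connect-src': ["'self'", 'https://zoom.us', 'https://*.zoom.us', 'wss://*.zoom.us'],
});
```

On a Node server, send it with `res.setHeader('Content-Security-Policy', csp)`.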

### WebAssembly CORS Error

**Symptom**: "Failed to load WebAssembly module"

**Cause**: WASM files blocked by CSP.

**Solution**: Add `'wasm-unsafe-eval'` or `'unsafe-eval'` (including the single quotes) to `script-src`:
```
script-src 'self' 'wasm-unsafe-eval' ...
```

## React Integration Issues

### Client Recreated on Every Render

**Symptom**: Multiple SDK instances, memory leaks.

**Cause**: `createClient()` in component body.

**Solution**:
```javascript
// WRONG
function App() {
  const client = ZoomMtgEmbedded.createClient(); // Created every render!
}

// CORRECT
function App() {
  const clientRef = useRef<typeof client | null>(null);
  
  useEffect(() => {
    if (!clientRef.current) {
      clientRef.current = ZoomMtgEmbedded.createClient();
    }
  }, []);
}
```

### "Cannot read property of null" on Container

**Symptom**: Error when initializing Component View.

**Cause**: Container element not ready.

**Solution**:
```javascript
// WRONG
await client.init({
  zoomAppRoot: document.getElementById('meeting'), // Might be null
});

// CORRECT (React)
const containerRef = useRef<HTMLDivElement>(null);

useEffect(() => {
  if (containerRef.current) {
    client.init({ zoomAppRoot: containerRef.current });
  }
}, []);

return <div ref={containerRef} />;
```

## Performance Issues

### Slow Join Time

**Causes & Solutions**:

1. **Not preloading WASM**
   ```javascript
   // Call early, before user clicks join
   ZoomMtg.preLoadWasm();
   ZoomMtg.prepareWebSDK();
   ```

2. **Network latency**
   - Use the China CDN for users in China
   - Self-host assets with `assetPath`

3. **Large bundle**
   - Use code splitting
   - Lazy load SDK
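
Lazy loading can be done with a dynamic `import()`, which most bundlers split into a separate chunk. A minimal sketch, assuming the SDK is installed from npm as `@zoom/meetingsdk`; `createLazyLoader` and `loadSdk` are hypothetical names:

```javascript
// Hypothetical helper: runs the importer once and shares the resulting promise.
function createLazyLoader(importer) {
  let pending = null;
  return () => {
    if (!pending) {
      pending = importer().catch((err) => {
        pending = null; // Allow a retry after a failed load
        throw err;
      });
    }
    return pending;
  };
}

// Assumption: npm package name; nothing is fetched until loadSdk() is called
const loadSdk = createLazyLoader(() => import('@zoom/meetingsdk'));
```

Calling `loadSdk()` when the meeting page opens, rather than on the join click, leaves time for the WASM preload in step 1.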

### Memory Leaks

**Symptom**: Browser memory grows over time.

**Causes**:
1. Multiple SDK instances
2. Not cleaning up on unmount
3. Event listeners not removed

**Solution**:
```javascript
ZoomMtg.init({
  leaveOnPageUnload: true,  // Leave the meeting automatically when the page unloads
});
```
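
A page-unload option does not help when a single-page app unmounts a component without unloading the page, so listeners still need explicit removal. A minimal sketch for Component View, assuming `client.off(event, callback)` mirrors `client.on()`; `createListenerRegistry` is a hypothetical helper:

```javascript
// Hypothetical helper: remembers every listener so all can be removed at once.
function createListenerRegistry(client) {
  const registered = [];
  return {
    on(event, callback) {
      client.on(event, callback);
      registered.push([event, callback]);
    },
    removeAll() {
      // splice(0) empties the list, so calling this twice is harmless
      for (const [event, callback] of registered.splice(0)) {
        client.off(event, callback); // Assumption: off() takes the same arguments as on()
      }
    },
  };
}
```

In React, register through the registry inside `useEffect` and return `() => registry.removeAll()` as the cleanup function.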

## Debug Mode

### Enable Debug Logging

**Client View**:
```javascript
ZoomMtg.init({
  debug: true,  // Logs to console
});
```

**Component View**:
```javascript
client.init({
  debug: true,
});
```

### Mobile Debugging

```javascript
// Use vConsole for mobile debugging
if (/iPhone|iPad|iPod|Android/i.test(navigator.userAgent)) {
  const vConsole = new VConsole();
}
```

## Getting Help

1. **Check error codes**: [troubleshooting/error-codes.md](error-codes.md)
2. **Official docs**: https://developers.zoom.us/docs/meeting-sdk/web/
3. **Developer forum**: https://devforum.zoom.us/
4. **GitHub issues**: https://github.com/zoom/meetingsdk-web-sample/issues
