# Zoom Meeting SDK Web - Error Codes

Reference for error codes returned by the Zoom Meeting SDK for Web, with causes and solutions.

## Quick Lookup

| Code Range | Category |
|------------|----------|
| 0-2 | General/Success |
| 3000-3999 | Meeting Validation |
| 4000-4999 | Connection Status |
| 6000+ | System/Service |
| 10000+ | SDK Version |
| 13000+ | Simulive |
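
The ranges above are handy for grouping errors in logs. A minimal sketch, assuming each open-ended range (`6000+`, `10000+`) stops where the next one begins; `errorCategory` is a hypothetical helper, not an SDK function.

```javascript
// Hypothetical helper: map a numeric error code to its Quick Lookup category.
// Assumption: open-ended ranges end where the next listed range starts.
function errorCategory(code) {
  if (code >= 13000) return 'Simulive';
  if (code >= 10000) return 'SDK Version';
  if (code >= 6000) return 'System/Service';
  if (code >= 4000 && code <= 4999) return 'Connection Status';
  if (code >= 3000 && code <= 3999) return 'Meeting Validation';
  if (code >= 0 && code <= 2) return 'General/Success';
  return 'Unknown'; // Codes that fall between the listed ranges
}

console.log(errorCategory(3712)); // Meeting Validation
```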

## General Errors (0-2)

| Code | Name | Description | Solution |
|------|------|-------------|----------|
| `0` | SUCCESS | Function invoked successfully | N/A |
| `1` | FAIL | General function error | Check parameters and SDK state |
| `2` | MEETING_NOT_INIT | Meeting not initialized | Call `init()` before `join()` |
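
Code `2` can be avoided by calling `join()` only after `init()` has reported success. A minimal Client View sketch, assuming `init()` accepts `success`/`error` callbacks the same way `join()` does; `initThenJoin` is a hypothetical wrapper.

```javascript
// Hypothetical wrapper: join only after init has succeeded.
// Assumption: zoomMtg.init() takes success/error callbacks like zoomMtg.join().
function initThenJoin(zoomMtg, initOptions, joinOptions) {
  return new Promise((resolve, reject) => {
    zoomMtg.init({
      ...initOptions,
      // join() runs inside the init success callback, never before it
      success: () =>
        zoomMtg.join({ ...joinOptions, success: resolve, error: reject }),
      error: reject,
    });
  });
}
```

Pass `ZoomMtg` as the first argument; failures from either step reject the same promise.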

## Meeting Validation Errors (3000-3999)

### Authentication Errors

| Code | Name | Description | Solution |
|------|------|-------------|----------|
| `3704` | API_KEY_INVALID | SDK Key/Client ID is invalid | Verify SDK credentials in Marketplace |
| `3705` | SIGNATURE_EXPIRED | JWT signature has expired | Generate new signature with valid `exp` |
| `3708` | ROLE_ERROR | Incorrect role in signature | Use role 0 (participant) or 1 (host) |
| `3710` | API_KEY_DISABLED | SDK Key is deactivated | Re-enable in Marketplace or create new app |
| `3712` | SIGNATURE_INVALID | Signature verification failed | Check SDK secret, verify signature generation |
| `3265` | TOKEN_ERROR | Token validation failed | Check ZAK/OBF token format and expiry |
| `3623` | TOKEN_ERROR_ALT | Token error (alternate) | Same as 3265 |
| `3713` | NO_PERMISSION | Insufficient permissions | Verify account permissions and scopes |
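
Because the signature is a JWT, expiry (3705) and role (3708) problems can often be spotted by decoding its payload before joining. A minimal Node.js sketch, assuming the claims are named `exp` and `role` and are numeric; `precheckSignature` is a hypothetical helper, and the codes it returns are a best guess at what Zoom would report.

```javascript
// Hypothetical helper: return the likely error code, or 0 if nothing looks wrong.
// It only decodes the payload; it does NOT verify the HMAC signature.
function precheckSignature(signature, nowSeconds = Math.floor(Date.now() / 1000)) {
  const parts = signature.split('.');
  if (parts.length !== 3) return 3712; // Not header.payload.signature

  let claims;
  try {
    claims = JSON.parse(Buffer.from(parts[1], 'base64url').toString('utf8'));
  } catch {
    return 3712; // Payload is not valid JSON
  }

  // Assumption: `exp` is in Unix seconds and `role` is a number
  if (typeof claims?.exp !== 'number' || claims.exp <= nowSeconds) return 3705;
  if (claims.role !== 0 && claims.role !== 1) return 3708;
  return 0;
}
```

A result of `0` does not rule out 3712, since a wrong SDK secret is invisible without checking the HMAC.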

### Meeting Errors

| Code | Name | Description | Solution |
|------|------|-------------|----------|
| `3001` | ERROR_NOT_EXIST | Meeting does not exist | Verify meeting number |
| `3003` | ERROR_NOT_HOST | Not meeting host | Use host's ZAK token to start |
| `3004` | WRONG_MEETING_PASSWORD | Incorrect password | Verify `passWord` (Client View) or `password` (Component View) |
| `3005` | ANOTHER_MEETING_RUNNING | Already in another meeting | Leave current meeting first |
| `3008` | MEETING_NOT_START | Meeting hasn't started | Wait for host or use "join before host" |
| `3009` | BE_REMOVED | User was removed from meeting | Cannot rejoin; contact host |
| `3610` | MEETING_NOT_EXIST_ALT | Meeting does not exist (alt) | Same as 3001 |
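
For 3004, note that the two views spell the password key differently. One way to keep shared code from using the wrong key is sketched here; `withPassword` and the `'client'`/`'component'` labels are hypothetical.

```javascript
// Join option key per view; the 'client' and 'component' labels are hypothetical.
const PASSWORD_KEY = { client: 'passWord', component: 'password' };

// Hypothetical helper: copy the join options and add the password under the right key.
function withPassword(view, joinOptions, meetingPassword) {
  const key = PASSWORD_KEY[view];
  if (!key) throw new Error(`Unknown view: ${view}`);
  return { ...joinOptions, [key]: meetingPassword };
}

console.log(withPassword('client', {}, 'abc')); // { passWord: 'abc' }
```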

### Registration & Login

| Code | Name | Description | Solution |
|------|------|-------------|----------|
| `3000` | EMAIL_REQUIRED | Email required for webinar | Provide `userEmail` in join params |
| `3099` | REGISTRATION_REQUIRED | Meeting requires registration | Get `tk` token from registration API |
| `3100` | LOGIN_REQUIRED | Zoom login required | Provide ZAK token for authenticated join |
| `3624` | HOST_EMAIL_REQUIRED | Host/alt host needed for webinar | Use host credentials to start |
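
For 3099, the `tk` value has to be pulled from the registration response. A minimal sketch that reads `registrant_id` from the response body; `registrantToken` and the sample response are hypothetical.

```javascript
// Hypothetical helper: read the registrant token from a registration response body.
function registrantToken(data) {
  const tk = data.registrant_id;
  if (!tk) throw new Error('Registration response has no registrant_id');
  return tk;
}

// Made-up response for illustration only
const tk = registrantToken({ registrant_id: 'abc123' });
console.log(tk); // abc123
```

Pass the result as `tk` in the join params; webinars also need `userEmail` (3000).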

### Host Errors

| Code | Name | Description | Solution |
|------|------|-------------|----------|
| `3625` | HOST_INACTIVE | Meeting host is inactive | Contact host to activate account |
| `3702` | HOST_NOT_FOUND | Host does not exist | Verify host account |
| `3709` | HOST_NOT_FOUND | Host not found (alt) | Same as 3702 |
| `3711` | CANT_HOST_CONCURRENT | Can't host multiple meetings | End other meeting first |

### Platform Restrictions

| Code | Name | Description | Solution |
|------|------|-------------|----------|
| `3603` | NOT_SUPPORT_WEBCLIENT | Web join not allowed | Admin must enable web client |
| `3608` | TSP_NOT_SUPPORT | TSP audio not supported on web | Use computer audio or phone |
| `3611` | USE_DESKTOP_OR_MOBILE | Browser join disabled | Use Zoom desktop/mobile app |
| `3620` | EMAIL_BLOCKED | Email blocked by admin | Contact account administrator |
| `3621` | NO_RESPONSE_FROM_WEB | Server timeout | Retry request |

## Connection Errors (4000-4999)

| Code | Name | Description | Solution |
|------|------|-------------|----------|
| `4000` | RE_CONNECTING | Reconnecting to meeting | Wait for reconnection |
| `4001` | DISCONNECT | Disconnected from meeting | Check network, try rejoining |
| `4003` | INVALID_PARAMETER | Invalid join parameter | Check all required fields |
| `4004` | MEETING_ENDED | Meeting has ended | Cannot join ended meeting |
| `4005` | MEETING_CAPACITY_REACHED | Meeting is full | Host needs to increase capacity |
| `4006` | MEETING_LOCKED | Meeting is locked | Host must unlock to allow joins |
| `4007` | REJECT_BARRIERS | Information barriers rejection | Contact admin about policies |
| `4008` | PARTICIPANT_EXIST | Already a participant | Leave the existing session before rejoining |
| `4009` | SERVER_ERROR | Internal server error | Retry request |
| `4011` | NOT_ALLOW_CROSS_JOIN | Cross-account join blocked | Publish app on Marketplace (see ToS section 6.1) |
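
Only 3621 and 4009 list "Retry request" as the solution; most other codes fail again until something changes. A minimal sketch using exponential backoff (a technique chosen here, not mandated by Zoom), assuming `join` is your own async function that rejects with an `errorCode`; `joinWithRetry` and its defaults are hypothetical.

```javascript
// Codes whose listed solution is "Retry request"
const RETRYABLE = new Set([3621, 4009]);

// Hypothetical helper; the attempt count and base delay are arbitrary defaults.
// Assumption: join() rejects with an object that has a numeric errorCode.
async function joinWithRetry(join, { attempts = 3, baseDelayMs = 1000 } = {}) {
  for (let attempt = 1; ; attempt++) {
    try {
      return await join();
    } catch (err) {
      if (!RETRYABLE.has(err.errorCode) || attempt >= attempts) throw err;
      // Double the wait after each failed attempt
      const delay = baseDelayMs * 2 ** (attempt - 1);
      await new Promise((resolve) => setTimeout(resolve, delay));
    }
  }
}
```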

## OBF/Anonymous Join Errors (March 2026+)

> **IMPORTANT**: Starting **March 2, 2026**, anonymous joins to external meetings (meetings outside your account) are blocked. You must provide a valid On Behalf Of (OBF) or Zoom Access Key (ZAK) token.

| Code | Name | Description | Solution |
|------|------|-------------|----------|
| `4012` | NOT_ALLOW_ANONYMOUS_JOIN | Anonymous join not allowed | Provide valid OBF or ZAK token |
| `4013` | USER_LEVEL_TOKEN_NOT_HAVE_HOST_ZAK_OBF | OBF/ZAK token invalid or missing | Verify token is not expired or malformed |

### 4012 Error Response

```json
{
  "meetingStatus": 3,
  "errorCode": 4012,
  "errorMessage": "Anonymous joins are not allowed for this SDK app. Authenticate the Zoom user and provide a ZAK or OBF token."
}
```

**Solutions for 4012:**
1. Generate OBF token via Zoom API
2. Or get user's ZAK token via `/users/me/zak`
3. Pass token in `obfToken` or `zak` join parameter
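
The ZAK route can be sketched as a server-side call. This assumes the base URL `https://api.zoom.us/v2`, an OAuth access token for the user sent as a Bearer header, and a JSON response with a `token` field; `fetchZak` is a hypothetical helper, so confirm the details against the ZAK Token API reference.

```javascript
// Hypothetical helper: fetch the authorized user's ZAK token (Node.js 18+ has fetch).
// Assumptions: base URL, Bearer auth, and a `token` field in the response body.
async function fetchZak(accessToken, fetchFn = fetch) {
  const res = await fetchFn('https://api.zoom.us/v2/users/me/zak', {
    headers: { Authorization: `Bearer ${accessToken}` },
  });
  if (!res.ok) throw new Error(`ZAK request failed with HTTP ${res.status}`);
  const { token } = await res.json();
  return token;
}
```

Keep the access token on the server and send only the returned value to the browser for the `zak` parameter.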

### 4013 Error Response

```json
{
  "meetingStatus": 3,
  "errorCode": 4013,
  "errorMessage": "The OBF or ZAK token is not provided or invalid. Make sure it's not expired or malformed."
}
```

**Solutions for 4013:**
1. Check token expiration (OBF tokens expire)
2. Verify token format is correct
3. Regenerate token if expired
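
One way to automate the last step is to request a new token and retry once when 4013 comes back. A minimal sketch; `joinWithFreshToken`, `join`, `getToken`, and `forceRefresh` are hypothetical names for your own code, not SDK APIs.

```javascript
// Hypothetical helper: on 4013, regenerate the token and retry exactly once.
// Assumptions: join(token) rejects with an errorCode; getToken may return a cached token.
async function joinWithFreshToken(join, getToken) {
  try {
    return await join(await getToken({ forceRefresh: false }));
  } catch (err) {
    if (err.errorCode !== 4013) throw err;
    // A second failure propagates to the caller
    return join(await getToken({ forceRefresh: true }));
  }
}
```

A single retry is enough: if a brand-new token is also rejected, expiry is unlikely to be the cause.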

## System Errors (6000+)

| Code | Name | Description | Solution |
|------|------|-------------|----------|
| `6603` | BLOCKED_BY_HOST_ADMIN | SDK Key blocked by host's admin | Contact host's admin to whitelist |

## SDK Version Errors (10000+)

| Code | Name | Description | Solution |
|------|------|-------------|----------|
| `10000` | SDK_VERSION_UNSUPPORTED | SDK version no longer supported | Upgrade to latest SDK version |

## Simulive Errors (13000+)

| Code | Name | Description | Solution |
|------|------|-------------|----------|
| `13208` | UNABLE_JOIN_ENDED_SIMULIVE | Simulive webinar has ended | Cannot join ended simulive |

## Error Handling Patterns

### Client View

```javascript
ZoomMtg.join({
  // ... options
  success: (res) => {
    console.log('Joined successfully');
  },
  error: (err) => {
    console.error('Join failed:', err);
    
    switch (err.errorCode) {
      case 3004:
        alert('Incorrect meeting password');
        break;
      case 3712:
        console.error('Signature invalid - check SDK secret');
        break;
      case 4012:
        console.error('OBF token required for external meetings');
        break;
      default:
        console.error(`Error ${err.errorCode}: ${err.errorMessage}`);
    }
  }
});
```

### Component View

```javascript
try {
  await client.join({
    // ... options
  });
} catch (error) {
  console.error('Join failed:', error);
  
  // error.reason contains error code
  // error.message contains description
  
  if (error.reason === 'WRONG_MEETING_PASSWORD') {
    alert('Incorrect password');
  }
}
```

### Listen for Connection Changes

```javascript
// Client View
ZoomMtg.inMeetingServiceListener('onMeetingStatus', (data) => {
  // status: 1=connecting, 2=connected, 3=disconnected, 4=reconnecting
  if (data.status === 3) {
    console.error('Disconnected:', data.errorCode);
  }
});

// Component View
client.on('connection-change', (payload) => {
  if (payload.state === 'Closed') {
    console.error('Connection closed:', payload.reason);
  }
});
```

## Common Error Scenarios

### "Signature is invalid" (3712)

**Causes:**
1. SDK Secret doesn't match SDK Key
2. Signature generated with wrong algorithm (must be HS256)
3. Clock skew between server and Zoom
4. Missing or incorrect `appKey` field in signature

**Debug Steps:**
1. Verify SDK Key and Secret in Marketplace
2. Check that the signature generation code signs with HS256 and sets `appKey` correctly
3. Ensure server time is accurate (NTP sync)
4. Test with official [auth-endpoint-sample](https://github.com/zoom/meetingsdk-auth-endpoint-sample)
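
For comparison with your own code, this sketch builds an HS256 JWT with Node's `crypto` module. `appKey`, `role`, and `exp` come from this page; the other claims (`sdkKey`, `mn`, `iat`, `tokenExp`), the 30-second backdate, and the two-hour lifetime are assumptions to check against the official sample. `generateSignature` is a hypothetical name.

```javascript
const { createHmac } = require('node:crypto');

const encode = (obj) => Buffer.from(JSON.stringify(obj)).toString('base64url');

// Hypothetical helper. Run it on a server so the SDK Secret never reaches the browser.
function generateSignature(sdkKey, sdkSecret, meetingNumber, role) {
  const iat = Math.floor(Date.now() / 1000) - 30; // Assumed backdate for clock skew
  const exp = iat + 2 * 60 * 60; // Assumed two-hour lifetime

  const header = encode({ alg: 'HS256', typ: 'JWT' });
  // Assumption: claim names other than appKey, role, and exp
  const payload = encode({
    appKey: sdkKey,
    sdkKey,
    mn: meetingNumber,
    role,
    iat,
    exp,
    tokenExp: exp,
  });

  // HS256 is HMAC-SHA256 over "header.payload", keyed with the SDK Secret
  const mac = createHmac('sha256', sdkSecret)
    .update(`${header}.${payload}`)
    .digest('base64url');
  return `${header}.${payload}.${mac}`;
}
```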

### "Meeting does not exist" (3001/3610)

**Causes:**
1. Typo in meeting number
2. Meeting was deleted
3. Meeting ID vs Meeting Number confusion

**Note:** Meeting ID (from API) and Meeting Number (shown in client) are the same.
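
Malformed input can be caught before calling `join()`. A minimal sketch, assuming the SDK expects a digits-only meeting number; `normalizeMeetingNumber` and the sample value are hypothetical.

```javascript
// Hypothetical helper: strip display separators and reject non-numeric input.
// Assumption: join() expects digits only.
function normalizeMeetingNumber(input) {
  const digits = String(input).replace(/[\s-]/g, '');
  if (!/^\d+$/.test(digits)) {
    throw new Error(`Not a numeric meeting number: ${input}`);
  }
  return digits;
}

console.log(normalizeMeetingNumber('123 4567 8901')); // 12345678901
```

This cannot detect a mistyped digit or a deleted meeting; those still return 3001/3610.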

### "Anonymous join not allowed" (4012)

**Causes:**
1. Joining meeting outside your account without authorization
2. No OBF or ZAK token provided

**Solutions:**
1. For bots: Use App Privilege Token (OBF)
2. For users: Get their ZAK token
3. For same-account meetings: No token needed
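
These three cases can be sketched as a function that returns the extra join params to merge in. `authParams` and its `sameAccount`/`isBot` flags are hypothetical; your app has to determine those values itself.

```javascript
// Hypothetical helper: pick the token param for each of the three cases.
// Assumption: the caller knows whether the meeting is in its own account.
function authParams({ sameAccount, isBot, obfToken, zak }) {
  if (sameAccount) return {}; // No token needed
  if (isBot) {
    if (!obfToken) throw new Error('OBF token required for bots');
    return { obfToken };
  }
  if (!zak) throw new Error('ZAK token required for users');
  return { zak };
}

console.log(authParams({ sameAccount: false, isBot: true, obfToken: 'x' })); // { obfToken: 'x' }
```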

### "Cross-account join blocked" (4011)

**Cause:** Your app isn't published on Marketplace and is trying to join meetings outside your account.

**Solutions (any one):**
1. Publish your app on Zoom Marketplace
2. Join only meetings within your account
3. Use an OBF token for authorization

## OBF Token Timeline

| Date | Enforcement |
|------|-------------|
| **February 7, 2026** | If OBF provided, must be valid (not expired/malformed) |
| **March 2, 2026** | Cannot join external meetings without valid OBF/ZAK |
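
The two dates apply different rules, which this sketch makes explicit. It compares calendar dates only (the table gives no time zone); `joinBlocked` and the `token` shape are hypothetical.

```javascript
// Dates from the table, as YYYY-MM-DD strings.
const OBF_VALIDATION_START = '2026-02-07';
const ANONYMOUS_BLOCK_START = '2026-03-02';

// Hypothetical model: token is undefined or { type: 'obf' | 'zak', valid: boolean }; date is a YYYY-MM-DD string.
function joinBlocked({ external, token, date }) {
  // From February 7: an OBF token is optional, but must be valid if sent
  if (date >= OBF_VALIDATION_START && token?.type === 'obf' && !token.valid) return true;
  // From March 2: external meetings need a valid OBF or ZAK token
  if (date >= ANONYMOUS_BLOCK_START && external && !token?.valid) return true;
  return false;
}
```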

## Additional Resources

- [OBF FAQ](https://developers.zoom.us/docs/meeting-sdk/obf-faq/)
- [Signature Generation](https://developers.zoom.us/docs/meeting-sdk/auth/)
- [ZAK Token API](https://developers.zoom.us/docs/api/users/#tag/users/get/users/me/zak)
