# Meeting SDK Windows 5-Minute Preflight Runbook

Use this before deep debugging.

## Skill Doc Standard Note

- Skill entrypoint is `SKILL.md`.
- This runbook is a recommended operational convention, not a required skill file.
- SDK/API names can drift between versions; validate current names against the official docs or `raw-docs/` before release.

## 1) Confirm Integration Surface

- Confirm the app embeds the Meeting SDK on Windows rather than only opening a REST `join_url`.
- Start with the default/full UI; move to custom UI only after join/start is stable.
- Wrapper platforms (Web/React Native/Electron) require extra runtime and bridge checks.

## 2) Confirm Required Credentials

- Meeting SDK app credentials (Client ID/Secret).
- Backend-generated Meeting SDK signature/JWT.
- Meeting identifiers (`meetingNumber`, password) and ZAK for host start flows when needed.
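
A minimal sketch of backend signature generation, assuming an HS256 JWT signed with the Client Secret. The claim names (`appKey`, `iat`, `exp`, `tokenExp`), the two-hour lifetime, the 30-second backdate, and the helper names are assumptions; validate the required claims and lifetime limits against current docs.

```python
import base64
import hashlib
import hmac
import json
import time


def b64url(data):
    """Base64url-encode bytes without padding, as JWT segments require."""
    return base64.urlsafe_b64encode(data).rstrip(b"=").decode("ascii")


def make_sdk_jwt(client_id, client_secret, ttl_s=7200, now=None):
    """Hypothetical helper: build an HS256 JWT. Run this on the backend only."""
    # Assumption: backdating iat by 30 s absorbs small clock skew.
    iat = int(time.time() if now is None else now) - 30
    header = {"alg": "HS256", "typ": "JWT"}
    # Assumption: claim names; confirm them against current docs.
    claims = {
        "appKey": client_id,
        "iat": iat,
        "exp": iat + ttl_s,
        "tokenExp": iat + ttl_s,
    }
    segments = [
        b64url(json.dumps(part, separators=(",", ":")).encode("utf-8"))
        for part in (header, claims)
    ]
    signing_input = ".".join(segments)
    # The signature covers "<header>.<claims>" and is keyed with the secret.
    digest = hmac.new(
        client_secret.encode("utf-8"),
        signing_input.encode("ascii"),
        hashlib.sha256,
    ).digest()
    return f"{signing_input}.{b64url(digest)}"
```

Timestamps are in seconds, not milliseconds; mixing the two units produces a token with invalid time claims.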

## 3) Confirm Lifecycle Order

1. Initialize the SDK and register event handlers.
2. Authenticate the SDK session with the signature/JWT and wait for the success result.
3. Join or start the meeting/webinar with role-appropriate credentials.
4. Handle in-meeting events and network/media state updates.
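
One way to enforce this order is a small guard that rejects skipped or repeated steps. This is a language-neutral model, not SDK code; `Stage` and `LifecycleGuard` are hypothetical names.

```python
from enum import IntEnum


class Stage(IntEnum):
    """Hypothetical stages mirroring the lifecycle order."""
    NEW = 0
    INITIALIZED = 1
    AUTHENTICATED = 2
    IN_MEETING = 3


class LifecycleGuard:
    """Hypothetical guard: allows only a move to the next stage."""

    def __init__(self):
        self.stage = Stage.NEW

    def advance(self, target):
        # Reject both skipped steps (join before auth) and repeats (double init).
        if target != self.stage + 1:
            raise RuntimeError(f"cannot move from {self.stage.name} to {target.name}")
        self.stage = target

    def can_join(self):
        # Join/start is valid only after auth and before entering a meeting.
        return self.stage is Stage.AUTHENTICATED
```

For steps that report their result asynchronously, call `advance` from the success handler rather than right after issuing the request, so the guard tracks confirmed state.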

## 4) Confirm Event/State Handling

- Correlate meeting/session state changes with participant identity and role.
- Handle reconnect and waiting-room transitions as explicit states.
- Keep callback/promise/event handlers idempotent so a repeated event does not trigger a duplicate action.
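
A sketch of an idempotent handler: state is keyed by meeting and participant, and the action fires only when the role or state changes. The state names and `MeetingStateTracker` are hypothetical, not SDK enums, and the sketch assumes events arrive on a single thread.

```python
# Hypothetical state names; map real SDK statuses onto them.
KNOWN_STATES = {"waiting_room", "in_meeting", "reconnecting", "ended"}


class MeetingStateTracker:
    """Hypothetical tracker; assumes single-threaded event delivery."""

    def __init__(self, on_change):
        self._last = {}  # (meeting_number, participant_id) -> (role, state)
        self._on_change = on_change

    def handle(self, meeting_number, participant_id, role, state):
        """Return True if the event triggered an action, False for a repeat."""
        if state not in KNOWN_STATES:
            # Fail loudly instead of silently ignoring an unmapped transition.
            raise ValueError(f"unhandled state: {state}")
        key = (meeting_number, participant_id)
        if self._last.get(key) == (role, state):
            return False  # Same event delivered again: do nothing.
        self._last[key] = (role, state)
        self._on_change(key, role, state)
        return True
```

Because only consecutive repeats are dropped, `in_meeting` -> `reconnecting` -> `in_meeting` still fires on each transition.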

## 5) Confirm Cleanup + Upgrade Posture

- Leave the meeting before releasing SDK resources.
- Remove listeners/subscriptions during component/app teardown.
- Re-check the quarterly SDK version enforcement windows before shipping an update.
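
Teardown is easiest to get right when each setup step registers its undo step immediately, so cleanup runs in reverse order even after an error. In this sketch `FakeSdk` and its method names are hypothetical stand-ins for the real SDK, and every call is assumed to be synchronous.

```python
from contextlib import ExitStack


class FakeSdk:
    """Hypothetical stand-in that only records the order of calls."""

    def __init__(self):
        self.calls = []

    def call(self, name):
        self.calls.append(name)


def run_session(sdk, in_meeting):
    # ExitStack runs callbacks last-in, first-out, including on exceptions.
    with ExitStack() as stack:
        sdk.call("init")
        stack.callback(sdk.call, "cleanup")
        sdk.call("add_listeners")
        stack.callback(sdk.call, "remove_listeners")
        sdk.call("join")
        # Assumption: leave completes before returning.
        stack.callback(sdk.call, "leave")
        in_meeting()
```

If leaving is asynchronous in the SDK version in use, wait for the meeting-ended event before removing listeners and releasing resources.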

## 6) Quick Probes

- Init and auth both succeed before any join/start attempt.
- Join/start completes exactly once on the target platform, with no state left over from a previous session.
- Core media controls (audio/video/share) respond to the expected events.
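
The ordering, join-count, and media probes can be checked against an ordered event log from one test session. The event names and `check_log` are hypothetical; they assume the app logs one entry per milestone.

```python
def check_log(events):
    """Hypothetical probe: return failure messages for one session's events."""
    failures = []
    # Treat "no join attempt" as a position after the last event.
    first_join = (
        events.index("join_requested") if "join_requested" in events else len(events)
    )
    # Init and auth must both appear before the first join/start attempt.
    for step in ("init_ok", "auth_ok"):
        if step not in events[:first_join]:
            failures.append(f"{step} missing before join/start")
    # Zero completions means a failed join; more than one suggests duplicates.
    completed = events.count("join_completed")
    if completed != 1:
        failures.append(f"join/start completed {completed} times")
    # Assumption: the test session toggles each media control at least once.
    for media in ("audio_changed", "video_changed", "share_changed"):
        if media not in events:
            failures.append(f"no {media} event")
    return failures
```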

## 7) Fast Decision Tree

- 401/signature errors -> check backend signature claims, clock skew, and app credential mismatch.
- UI loads but cannot join -> check for a wrong role, ZAK, or password field, or invalid meeting data.
- Duplicate or missing events -> check for listeners attached multiple times or detached too early.
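
For the 401/signature branch, a backend-side check can separate the three causes. A minimal sketch, assuming an HS256 JWT with `appKey`, `iat`, and `exp` claims in seconds; those claim names, the 60-second tolerance, and `diagnose_jwt` are assumptions.

```python
import base64
import hashlib
import hmac
import json
import time


def diagnose_jwt(token, client_id, client_secret, now=None, skew_s=60):
    """Hypothetical helper: list likely causes of a signature rejection."""
    now = time.time() if now is None else now
    header, payload, signature = token.split(".")
    findings = []

    # Recompute the HS256 signature to detect a wrong Client Secret.
    digest = hmac.new(
        client_secret.encode("utf-8"),
        f"{header}.{payload}".encode("ascii"),
        hashlib.sha256,
    ).digest()
    expected = base64.urlsafe_b64encode(digest).rstrip(b"=").decode("ascii")
    if not hmac.compare_digest(expected, signature):
        findings.append("signed with a different Client Secret")

    # Restore the base64 padding that JWT segments omit, then decode.
    claims = json.loads(base64.urlsafe_b64decode(payload + "=" * (-len(payload) % 4)))
    # Assumption: required claim names; confirm them against current docs.
    missing = [name for name in ("appKey", "iat", "exp") if name not in claims]
    if missing:
        return findings + [f"missing claims: {', '.join(missing)}"]

    if claims["appKey"] != client_id:
        findings.append("appKey does not match Client ID")
    if claims["iat"] > now + skew_s:
        findings.append("iat is in the future (clock skew or milliseconds)")
    if claims["exp"] <= now:
        findings.append("token expired")
    return findings
```

Pass `now` from a trusted clock when testing for skew; comparing against the clock that issued the token hides the problem.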

## 8) Source Checkpoints

### Official docs

- https://developers.zoom.us/docs/meeting-sdk/windows/
- https://marketplacefront.zoom.us/sdk/meeting/windows/annotated.html

### Raw docs in repo

- `raw-docs/developers.zoom.us/docs/meeting-sdk/windows/`
- `raw-docs/marketplacefront.zoom.us/sdk/meeting-sdk/windows/`
