---
name: zoom-meeting-sdk-windows
description: |
  Zoom Meeting SDK for Windows - Native C++ SDK for embedding Zoom meetings into Windows desktop
  applications. Supports custom UI architecture with raw video/audio data, headless bots, and deep
  integration with meeting features. Includes SDK architecture patterns and Windows message loop handling.
user-invocable: false
triggers:
  - "meeting sdk windows"
  - "windows meeting sdk"
  - "windows meeting bot"
  - "c++ meeting sdk windows"
  - "custom ui meeting windows"
---

# Zoom Meeting SDK (Windows)

Embed Zoom meeting capabilities into Windows desktop applications for native C++ integrations and headless bots.

## New to Zoom SDK? Start Here!

**The fastest way to master the SDK:**

1. **[SDK Architecture Pattern](concepts/sdk-architecture-pattern.md)** - Learn the universal pattern that works for ALL 35+ features
2. **[Authentication Pattern](examples/authentication-pattern.md)** - Get a working bot joining meetings
3. **[Windows Message Loop](troubleshooting/windows-message-loop.md)** - Fix the #1 reason callbacks don't fire

**Building a Custom UI?**
- [Custom UI Architecture](concepts/custom-ui-architecture.md) - How SDK rendering actually works (child HWNDs, D3D, etc.)
- [Custom UI Video Rendering Example](examples/custom-ui-video-rendering.md) - Complete working code
- [SDK-Rendered vs Self-Rendered](concepts/custom-ui-vs-raw-data.md) - Choose the right approach
- [Custom UI Interface Methods](references/interface-methods.md) - All 13 required virtual methods

**Having issues?**
- Build errors → [Build Errors Guide](troubleshooting/build-errors.md)
- Callbacks not firing → [Windows Message Loop](troubleshooting/windows-message-loop.md)
- Quick diagnostics → [Common Issues](troubleshooting/common-issues.md)
- Performance / service quality → [service-quality.md](examples/service-quality.md)
- Deployment notes → [deployment.md](references/deployment.md)
- MSBuild from git bash → [Build Errors Guide](troubleshooting/build-errors.md#msbuild-command-pattern)
- Complete navigation → [SKILL.md](SKILL.md)

## Prerequisites

- Zoom app with Meeting SDK credentials (Client ID & Secret)
- Visual Studio 2019/2022 or later
- Windows 10 or later
- C++ development environment
- vcpkg for dependency management

> **Need help with authentication?** See the **[zoom-oauth](../../oauth/SKILL.md)** skill for JWT token generation.

## Project Preferences & Learnings

> **IMPORTANT**: These are hard-won preferences from real project experience. Follow these when creating new projects.

### Do NOT use CMake: use a native Visual Studio `.vcxproj`

**Always create a native Visual Studio `.sln` + `.vcxproj` project**, not a CMake project. Reasons:
- More standard and familiar for Windows C++ developers
- Developers can double-click the `.sln` to open in Visual Studio immediately
- Project settings (include dirs, lib dirs, preprocessor defines) are easier to see and edit in the VS Property Pages UI
- No extra CMake tooling or configuration step required
- Friendlier and easier for developers to understand and maintain

### `config.json` must be visible in Solution Explorer

The `config.json` file (containing `sdk_jwt`, `meeting_number`, `passcode`, and an optional `zak`) must be:
1. **Included in the `.vcxproj`** as a `<None>` item with `<CopyToOutputDirectory>PreserveNewest</CopyToOutputDirectory>`
2. **Placed in a "Config" filter** in the `.vcxproj.filters` file so it appears under a "Config" folder in Solution Explorer
3. **Easily editable** by developers directly from Solution Explorer; they should never have to hunt for it in File Explorer

Example `.vcxproj` entry:
```xml
<ItemGroup>
  <None Include="config.json">
    <CopyToOutputDirectory>PreserveNewest</CopyToOutputDirectory>
  </None>
</ItemGroup>
```

Example `.vcxproj.filters` entry:
```xml
<ItemGroup>
  <Filter Include="Config">
    <UniqueIdentifier>{GUID-HERE}</UniqueIdentifier>
  </Filter>
</ItemGroup>
<ItemGroup>
  <None Include="config.json">
    <Filter>Config</Filter>
  </None>
</ItemGroup>
```

## Overview

The Windows SDK is a **C++ native SDK** designed for:
- **Desktop applications** - Native Windows apps with full UI control
- **Headless bots** - Join meetings without UI
- **Raw media access** - Capture/send audio/video streams
- **Recording** - Record meetings locally or to the cloud

### Key Architectural Insight

The SDK follows a **universal 3-step pattern** for every feature:
1. **Get controller** (singleton): `meetingService->Get[Feature]Controller()`
2. **Implement event listener**: `class MyListener : public I[Feature]Event { ... }`
3. **Register and use**: `controller->SetEvent(listener)` then call methods

**This works for ALL features**: audio, video, chat, recording, participants, screen sharing, breakout rooms, webinars, Q&A, polling, whiteboard, and 20+ more!

Learn more: **[SDK Architecture Pattern Guide](concepts/sdk-architecture-pattern.md)**
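
The three steps can be sketched without the SDK. Every `Demo*` type here is a hypothetical stand-in, not a Zoom class, and the controller calls the listener synchronously for simplicity (the real SDK delivers events through the Windows message loop). The sketch shows the shape of the pattern and why the listener should be registered before the feature is used.

```cpp
#include <cassert>
#include <string>
#include <vector>

// Hypothetical stand-in for an I[Feature]Event interface.
class IDemoChatEvent {
public:
    virtual ~IDemoChatEvent() = default;
    virtual void onMessage(const std::string& text) = 0;
};

// Hypothetical stand-in for a feature controller.
class DemoChatController {
public:
    void SetEvent(IDemoChatEvent* listener) { listener_ = listener; }
    void Send(const std::string& text) {
        if (listener_) listener_->onMessage(text);  // No listener: the event is lost
    }
private:
    IDemoChatEvent* listener_ = nullptr;
};

// Hypothetical stand-in for the meeting service; it owns one controller instance.
class DemoMeetingService {
public:
    DemoChatController* GetChatController() { return &chat_; }
private:
    DemoChatController chat_;
};

// Step 2: implement the event listener.
class CollectingListener : public IDemoChatEvent {
public:
    void onMessage(const std::string& text) override { received.push_back(text); }
    std::vector<std::string> received;
};

std::vector<std::string> RunPattern() {
    DemoMeetingService service;
    CollectingListener listener;

    DemoChatController* chat = service.GetChatController();  // Step 1: get controller
    assert(chat != nullptr);

    chat->Send("before");       // Sent before registration, never observed
    chat->SetEvent(&listener);  // Step 3: register...
    chat->Send("after");        // ...and use
    return listener.received;
}
```

Only `"after"` reaches the listener, which is why the examples in this guide call `SetEvent` before `SDKAuth` or `Join`.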

## Quick Start

### 1. Download Windows SDK

Download from [Zoom Marketplace](https://marketplace.zoom.us/):
- Extract `zoom-meeting-sdk-windows_x86_64-{version}.zip`

### 2. Setup Project Structure

```
your-project/
  YourApp/
    SDK/
      x64/
        bin/          # DLL files and dependencies
        h/            # Header files
        lib/          # sdk.lib
      x86/
        bin/
        h/
        lib/
    YourApp.cpp
    YourApp.sln       # Next to SDK/, so $(SolutionDir)SDK resolves
    YourApp.vcxproj
    config.json
```

Copy SDK files:
```cmd
xcopy /E /I sdk-package\x64 your-project\YourApp\SDK\x64\
xcopy /E /I sdk-package\x86 your-project\YourApp\SDK\x86\
```

### 3. Install Dependencies (vcpkg)

```powershell
# Install vcpkg
git clone https://github.com/Microsoft/vcpkg.git C:\vcpkg
cd C:\vcpkg
.\bootstrap-vcpkg.bat
.\vcpkg integrate install

# Install dependencies
.\vcpkg install jsoncpp:x64-windows
.\vcpkg install curl:x64-windows
```

### 4. Configure Visual Studio Project

**Project Properties → C/C++ → General → Additional Include Directories:**
```
$(SolutionDir)SDK\$(PlatformTarget)\h
C:\vcpkg\packages\jsoncpp_x64-windows\include
C:\vcpkg\packages\curl_x64-windows\include
```

**Project Properties → Linker → General → Additional Library Directories:**
```
$(SolutionDir)SDK\$(PlatformTarget)\lib
```

**Project Properties → Linker → Input → Additional Dependencies:**
```
sdk.lib
```

**Post-Build Event** (Copy DLLs to output):
```cmd
xcopy /Y /D "$(SolutionDir)SDK\$(PlatformTarget)\bin\*.*" "$(OutDir)"
```

### 5. Configure Credentials

Create `config.json`:
```json
{
  "sdk_jwt": "YOUR_JWT_TOKEN",
  "meeting_number": "1234567890",
  "passcode": "password123",
  "zak": ""
}
```
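
The config stores every value as a narrow string, while the join code expects a `UINT64` meeting number and wide strings. A minimal sketch of the conversions, assuming the JSON has already been parsed (for example with jsoncpp); `ParseMeetingNumber` and `WidenAscii` are hypothetical helpers, not SDK functions.

```cpp
#include <cassert>
#include <cstdint>
#include <string>

// Hypothetical helper: converts "123 456 7890" or "1234567890" to an integer.
// Returns false on empty input, unexpected characters, or possible overflow.
bool ParseMeetingNumber(const std::string& text, std::uint64_t& out) {
    std::uint64_t value = 0;
    int digits = 0;
    for (char c : text) {
        if (c == ' ' || c == '-') continue;    // Tolerate pasted separators
        if (c < '0' || c > '9') return false;
        if (++digits > 19) return false;       // 19 digits always fit in 64 bits
        value = value * 10 + static_cast<std::uint64_t>(c - '0');
    }
    if (digits == 0) return false;
    out = value;
    return true;
}

// Hypothetical helper: widens byte by byte. Assumes ASCII input, such as a JWT.
std::wstring WidenAscii(const std::string& text) {
    std::wstring wide;
    wide.reserve(text.size());
    for (char c : text) {
        assert(static_cast<unsigned char>(c) < 0x80);
        wide.push_back(static_cast<wchar_t>(c));
    }
    return wide;
}
```

For values that may contain non-ASCII text, such as a display name, convert with `MultiByteToWideChar(CP_UTF8, ...)` instead.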

### 6. Build & Run

- Open solution in Visual Studio
- Select the x64 or x86 configuration (x86 also needs the `x86-windows` vcpkg packages and matching include paths)
- Press F5 to build and run

## Core Workflow

```
┌─────────────┐    ┌─────────────┐    ┌─────────────┐    ┌─────────────┐
│  InitSDK    │───►│  AuthSDK    │───►│ JoinMeeting │───►│ Raw Data    │
│             │    │  (JWT)      │    │             │    │ Subscribe   │
└─────────────┘    └─────────────┘    └─────────────┘    └─────────────┘
                         │                   │
                         ▼                   ▼
                   OnAuthComplete      onInMeeting
                     callback           callback
```

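**⚠️ CRITICAL**: Run a Windows message loop, or callbacks won't fire!
```cpp
// Requires <windows.h>, <thread>, and <chrono>
bool done = false;  // Set to true when the app should exit
while (!done) {
    MSG msg;
    while (PeekMessage(&msg, NULL, 0, 0, PM_REMOVE)) {
        if (msg.message == WM_QUIT) { done = true; break; }
        TranslateMessage(&msg);
        DispatchMessage(&msg);
    }
    std::this_thread::sleep_for(std::chrono::milliseconds(100));
}
```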
See: [Windows Message Loop Guide](troubleshooting/windows-message-loop.md)
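
The dependency on the loop can be modeled with a plain queue. `FakeMessageQueue` and `StartWorkflow` are hypothetical and only approximate the behavior described here: SDK calls return immediately, and each result waits in the queue until something drains it.

```cpp
#include <cassert>
#include <cstddef>
#include <deque>
#include <functional>
#include <utility>

// Hypothetical model of a thread's message queue.
class FakeMessageQueue {
public:
    void Post(std::function<void()> callback) {
        assert(callback != nullptr);
        pending_.push_back(std::move(callback));
    }

    // Plays the role of the PeekMessage/DispatchMessage loop.
    // Returns how many callbacks ran, including ones posted while pumping.
    std::size_t Pump() {
        std::size_t count = 0;
        while (!pending_.empty()) {
            std::function<void()> callback = std::move(pending_.front());
            pending_.pop_front();
            callback();
            ++count;
        }
        return count;
    }

private:
    std::deque<std::function<void()>> pending_;
};

struct WorkflowState {
    bool authenticated = false;
    bool inMeeting = false;
};

// Models auth followed by join: each result arrives as a queued callback.
void StartWorkflow(FakeMessageQueue& queue, WorkflowState& state) {
    queue.Post([&queue, &state] {
        state.authenticated = true;                        // Auth callback
        queue.Post([&state] { state.inMeeting = true; });  // Join callback
    });
}
```

After `StartWorkflow` returns, both flags stay `false` until `Pump()` is called, however long the thread waits.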

## Code Examples

> **💡 Pro Tip**: These are minimal examples. For complete, tested code see:
> - [Authentication Pattern](examples/authentication-pattern.md) - Full auth workflow
> - [Raw Video Capture](examples/raw-video-capture.md) - Complete video capture
> - [SDK Architecture Pattern](concepts/sdk-architecture-pattern.md) - Implement any feature

### Important: Include Order

**CRITICAL**: Include headers in this exact order or you'll get build errors:

```cpp
#include <windows.h>      // MUST be first
#include <cstdint>         // MUST be second (SDK headers use uint32_t)
// ... other standard headers ...
#include <zoom_sdk.h>
#include <meeting_service_components/meeting_audio_interface.h>  // BEFORE participants!
#include <meeting_service_components/meeting_participants_ctrl_interface.h>
```

See: [Build Errors Guide](troubleshooting/build-errors.md) for all dependency fixes.

### 1. Initialize SDK

```cpp
#include <windows.h>
#include <cstdint>
#include <iostream>
#include <zoom_sdk.h>

using namespace ZOOM_SDK_NAMESPACE;

bool InitMeetingSDK() {
    InitParam initParam;
    initParam.strWebDomain = L"https://zoom.us";
    initParam.strSupportUrl = L"https://zoom.us";
    initParam.emLanguageID = LANGUAGE_English;
    initParam.enableLogByDefault = true;
    initParam.enableGenerateDump = true;
    
    SDKError err = InitSDK(initParam);
    if (err != SDKERR_SUCCESS) {
        std::wcout << L"InitSDK failed: " << err << std::endl;
        return false;
    }
    return true;
}
```

### 2. Authenticate with JWT

```cpp
#include <windows.h>
#include <cstdint>
#include <auth_service_interface.h>
#include "AuthServiceEventListener.h"

IAuthService* authService = nullptr;

void OnAuthenticationComplete() {
    std::cout << "Authentication successful!" << std::endl;
    JoinMeeting();  // Proceed to join meeting
}

bool AuthenticateSDK(const std::wstring& jwtToken) {
    CreateAuthService(&authService);
    if (!authService) return false;
    
    // Set event listener BEFORE calling SDKAuth
    authService->SetEvent(new AuthServiceEventListener(&OnAuthenticationComplete));
    
    // Authenticate with JWT
    AuthContext authContext;
    authContext.jwt_token = jwtToken.c_str();
    
    SDKError err = authService->SDKAuth(authContext);
    if (err != SDKERR_SUCCESS) {
        std::wcout << L"SDKAuth failed: " << err << std::endl;
        return false;
    }
    
    // CRITICAL: Add message loop or callback won't fire!
    // See complete example: examples/authentication-pattern.md
    
    return true;
}
```

**AuthServiceEventListener.h:**
```cpp
#pragma once
#include <windows.h>
#include <cstdint>
#include <auth_service_interface.h>
#include <iostream>

using namespace ZOOM_SDK_NAMESPACE;

class AuthServiceEventListener : public IAuthServiceEvent {
public:
    AuthServiceEventListener(void (*onComplete)()) 
        : onAuthComplete(onComplete) {}
    
    void onAuthenticationReturn(AuthResult ret) override {
        if (ret == AUTHRET_SUCCESS && onAuthComplete) {
            onAuthComplete();
        } else {
            std::cout << "Auth failed: " << ret << std::endl;
        }
    }
    
    // Must implement ALL pure virtual methods (6 total)
    void onLoginReturnWithReason(LOGINSTATUS ret, IAccountInfo* info, LoginFailReason reason) override {}
    void onLogout() override {}
    void onZoomIdentityExpired() override {}
    void onZoomAuthIdentityExpired() override {}
#if defined(WIN32)
    void onNotificationServiceStatus(SDKNotificationServiceStatus status, SDKNotificationServiceError error) override {}
#endif

private:
    void (*onAuthComplete)();
};
```

**See complete working code**: [Authentication Pattern Guide](examples/authentication-pattern.md)
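
A cheap shape check before `SDKAuth` can catch a leftover placeholder or a copy-paste error early. This sketch relies only on the standard compact form of a signed JWT (three non-empty base64url segments separated by dots). `LooksLikeJwt` is a hypothetical helper; it does not verify the signature, claims, or expiry.

```cpp
#include <cassert>
#include <cstddef>
#include <string>

// Hypothetical helper: checks the header.payload.signature shape only.
bool LooksLikeJwt(const std::wstring& token) {
    int segments = 1;
    std::size_t segmentLength = 0;
    for (wchar_t c : token) {
        if (c == L'.') {
            if (segmentLength == 0) return false;  // Empty segment
            ++segments;
            segmentLength = 0;
            continue;
        }
        const bool base64url = (c >= L'A' && c <= L'Z') || (c >= L'a' && c <= L'z') ||
                               (c >= L'0' && c <= L'9') || c == L'-' || c == L'_';
        if (!base64url) return false;  // Catches stray spaces, quotes, newlines
        ++segmentLength;
    }
    return segments == 3 && segmentLength > 0;
}

// Usage: the config.json placeholder is rejected before any network call.
void JwtShapeExample() {
    assert(!LooksLikeJwt(L"YOUR_JWT_TOKEN"));
    assert(LooksLikeJwt(L"aaa.bbb.ccc"));
}
```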

### 3. Join Meeting

```cpp
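#include <windows.h>
#include <cstdint>
#include <iostream>
#include <string>
#include <zoom_sdk.h>  // CreateMeetingService
#include <meeting_service_interface.h>
#include "MeetingServiceEventListener.h"

IMeetingService* meetingService = nullptr;

// Fires on MEETING_STATUS_CONNECTING, before the bot is actually in the meeting
void OnMeetingJoined() {
    std::cout << "Joining meeting..." << std::endl;
}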

void OnInMeeting() {
    std::cout << "In meeting now!" << std::endl;
    // Start raw data capture here
}

void OnMeetingEnds() {
    std::cout << "Meeting ended" << std::endl;
}

bool JoinMeeting(UINT64 meetingNumber, const std::wstring& password) {
    CreateMeetingService(&meetingService);
    if (!meetingService) return false;
    
    // Set event listener
    meetingService->SetEvent(
        new MeetingServiceEventListener(&OnMeetingJoined, &OnMeetingEnds, &OnInMeeting)
    );
    
    // Prepare join parameters
    JoinParam joinParam;
    joinParam.userType = SDK_UT_WITHOUT_LOGIN;
    
    JoinParam4WithoutLogin& params = joinParam.param.withoutloginuserJoin;
    params.meetingNumber = meetingNumber;
    params.userName = L"Bot User";
    params.psw = password.c_str();
    params.isVideoOff = false;
    params.isAudioOff = false;
    
    SDKError err = meetingService->Join(joinParam);
    if (err != SDKERR_SUCCESS) {
        std::wcout << L"Join failed: " << err << std::endl;
        return false;
    }
    return true;
}
```

**MeetingServiceEventListener.h:**
```cpp
#pragma once
#include <windows.h>
#include <cstdint>
#include <meeting_service_interface.h>
#include <iostream>

using namespace ZOOM_SDK_NAMESPACE;

class MeetingServiceEventListener : public IMeetingServiceEvent {
public:
    MeetingServiceEventListener(
        void (*onJoined)(),
        void (*onEnded)(), 
        void (*onInMeeting)()
    ) : onMeetingJoined(onJoined), 
        onMeetingEnded(onEnded),
        onInMeetingCallback(onInMeeting) {}
    
    void onMeetingStatusChanged(MeetingStatus status, int iResult) override {
        if (status == MEETING_STATUS_CONNECTING) {
            if (onMeetingJoined) onMeetingJoined();
        }
        else if (status == MEETING_STATUS_INMEETING) {
            if (onInMeetingCallback) onInMeetingCallback();
        }
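        else if (status == MEETING_STATUS_FAILED) {
            // Join() can return success and still fail later; iResult holds the fail code
            std::cout << "Meeting failed: " << iResult << std::endl;
        }
        else if (status == MEETING_STATUS_ENDED) {
            if (onMeetingEnded) onMeetingEnded();
        }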
    }
    
    // Must implement ALL pure virtual methods (9 total)
    void onMeetingStatisticsWarningNotification(StatisticsWarningType type) override {}
    void onMeetingParameterNotification(const MeetingParameter* param) override {}
    void onSuspendParticipantsActivities() override {}
    void onAICompanionActiveChangeNotice(bool isActive) override {}
    void onMeetingTopicChanged(const zchar_t* sTopic) override {}
    void onMeetingFullToWatchLiveStream(const zchar_t* sLiveStreamUrl) override {}
    void onUserNetworkStatusChanged(MeetingComponentType type, ConnectionQuality level, unsigned int userId, bool uplink) override {}
#if defined(WIN32)
    void onAppSignalPanelUpdated(IMeetingAppSignalHandler* pHandler) override {}
#endif

private:
    void (*onMeetingJoined)();
    void (*onMeetingEnded)();
    void (*onInMeetingCallback)();
};
```

**See all required methods**: [Interface Methods Guide](references/interface-methods.md)
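
Plain function pointers cannot capture state, which pushes apps toward globals. One alternative is to route statuses to `std::function` handlers. A minimal sketch: `DemoStatus` is a hypothetical stand-in for `MeetingStatus`, and `StatusRouter` is not part of the SDK; a real listener would call `Dispatch` from `onMeetingStatusChanged`.

```cpp
#include <cassert>
#include <functional>
#include <map>
#include <utility>

// Hypothetical subset of meeting states, standing in for MeetingStatus.
enum class DemoStatus { Connecting, InMeeting, Failed, Ended };

// Hypothetical router: at most one handler per status.
class StatusRouter {
public:
    using Handler = std::function<void(int result)>;

    void On(DemoStatus status, Handler handler) {
        assert(handler != nullptr);
        handlers_[status] = std::move(handler);  // Replaces any earlier handler
    }

    // Returns false when no handler is registered, so the caller can log it.
    bool Dispatch(DemoStatus status, int result) const {
        auto it = handlers_.find(status);
        if (it == handlers_.end()) return false;
        it->second(result);
        return true;
    }

private:
    std::map<DemoStatus, Handler> handlers_;
};
```

A handler such as `router.On(DemoStatus::Failed, [&](int code) { lastError = code; });` can then update local state directly.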

### 4. Subscribe to Raw Video

```cpp
#include <windows.h>
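#include <cstdint>
#include <chrono>
#include <iostream>
#include <thread>
#include <meeting_service_interface.h>
#include <meeting_service_components/meeting_recording_interface.h>
#include <rawdata/zoom_rawdata_api.h>
#include <rawdata/rawdata_renderer_interface.h>
#include <zoom_sdk_raw_data_def.h>  // REQUIRED for YUVRawDataI420
#include "ZoomSDKRendererDelegate.h"

extern IMeetingService* meetingService;  // Created in step 3

IZoomSDKRenderer* videoHelper = nullptr;
ZoomSDKRendererDelegate* videoSource = new ZoomSDKRendererDelegate();

bool StartVideoCapture(uint32_t userId) {
    // STEP 1: Start raw recording FIRST (required!)
    IMeetingRecordingController* recordCtrl = 
        meetingService->GetMeetingRecordingController();
    if (!recordCtrl) return false;
    
    SDKError canStart = recordCtrl->CanStartRawRecording();
    if (canStart != SDKERR_SUCCESS) {
        std::cout << "Cannot start recording: " << canStart << std::endl;
        return false;
    }
    
    SDKError started = recordCtrl->StartRawRecording();
    if (started != SDKERR_SUCCESS) {
        std::cout << "StartRawRecording failed: " << started << std::endl;
        return false;
    }
    
    // Wait for recording to initialize (keep it short: no messages are pumped while sleeping)
    std::this_thread::sleep_for(std::chrono::milliseconds(500));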
    
    // STEP 2: Create renderer
    SDKError err = createRenderer(&videoHelper, videoSource);
    if (err != SDKERR_SUCCESS || !videoHelper) {
        std::cout << "createRenderer failed: " << err << std::endl;
        return false;
    }
    
    // STEP 3: Set resolution and subscribe
    videoHelper->setRawDataResolution(ZoomSDKResolution_720P);
    err = videoHelper->subscribe(userId, RAW_DATA_TYPE_VIDEO);
    if (err != SDKERR_SUCCESS) {
        std::cout << "Subscribe failed: " << err << std::endl;
        return false;
    }
    
    std::cout << "Video capture started! Frames arrive in onRawDataFrameReceived()" << std::endl;
    return true;
}
```

**ZoomSDKRendererDelegate.h:**
```cpp
#pragma once
#include <windows.h>
#include <cstdint>
#include <rawdata/rawdata_renderer_interface.h>
#include <zoom_sdk_raw_data_def.h>
#include <fstream>
#include <iostream>

using namespace ZOOM_SDK_NAMESPACE;

class ZoomSDKRendererDelegate : public IZoomSDKRendererDelegate {
public:
    void onRawDataFrameReceived(YUVRawDataI420* data) override {
        if (!data) return;
        
        // YUV420 (I420) format: Y plane + U plane + V plane
        int width = data->GetStreamWidth();
        int height = data->GetStreamHeight();
        
        // Calculate buffer sizes
        // Y = full resolution, U/V = quarter resolution each
        size_t ySize = width * height;
        size_t uvSize = ySize / 4;  // (width/2) * (height/2)
        
        // Total size: width * height * 1.5 bytes
        
        // Save to file (playback: ffplay -f rawvideo -pixel_format yuv420p -video_size 1280x720 output.yuv)
        std::ofstream outputFile("output.yuv", std::ios::binary | std::ios::app);
        outputFile.write(data->GetYBuffer(), ySize);    // Brightness
        outputFile.write(data->GetUBuffer(), uvSize);   // Blue-difference
        outputFile.write(data->GetVBuffer(), uvSize);   // Red-difference
        outputFile.close();
    }
    
    void onRawDataStatusChanged(RawDataStatus status) override {
        std::cout << "Raw data status: " << status << std::endl;
    }
    
    void onRendererBeDestroyed() override {
        std::cout << "Renderer destroyed" << std::endl;
    }
};
```

**Complete video capture guide**: [Raw Video Capture Guide](examples/raw-video-capture.md)
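
The plane arithmetic can be checked on its own. A minimal sketch for tightly packed planes (no row padding); `I420Layout` and `ComputeI420Layout` are hypothetical names.

```cpp
#include <cassert>
#include <cstddef>

// Hypothetical result type: byte counts for one I420 frame.
struct I420Layout {
    std::size_t ySize;   // Luma plane, one byte per pixel
    std::size_t uvSize;  // Size of EACH chroma plane (U or V)
    std::size_t total;   // Y + U + V
};

I420Layout ComputeI420Layout(std::size_t width, std::size_t height) {
    assert(width > 0 && height > 0);
    const std::size_t y = width * height;
    // Chroma is subsampled 2x in both directions.
    const std::size_t uv = (width / 2) * (height / 2);
    return {y, uv, y + 2 * uv};
}
```

A 1280x720 frame needs 921,600 + 2 × 230,400 = 1,382,400 bytes, so an uncompressed capture at 30 fps would grow by about 41 MB per second. For even dimensions the result matches `ySize / 4`.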

### 5. Subscribe to Raw Audio

```cpp
#include <rawdata/rawdata_audio_helper_interface.h>

class ZoomSDKAudioRawDataDelegate : public IZoomSDKAudioRawDataDelegate {
public:
    void onMixedAudioRawDataReceived(AudioRawData* data) override {
        // Process PCM audio (mixed from all participants)
        std::ofstream pcmFile("audio.pcm", std::ios::binary | std::ios::app);
        pcmFile.write((char*)data->GetBuffer(), data->GetBufferLen());
        pcmFile.close();
    }
    
    void onOneWayAudioRawDataReceived(AudioRawData* data, uint32_t node_id) override {
        // Process audio from specific participant
    }
};

// Subscribe to audio
IZoomSDKAudioRawDataHelper* audioHelper = GetAudioRawdataHelper();
audioHelper->subscribe(new ZoomSDKAudioRawDataDelegate());
```
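
The buffer is raw PCM, so its duration and loudness can be read straight from the bytes. A minimal sketch, assuming signed 16-bit little-endian samples (the `s16le` format this guide uses for playback); `PcmSeconds` and `PeakAmplitude` are hypothetical helpers that could take `GetBuffer()` and `GetBufferLen()` as input.

```cpp
#include <algorithm>
#include <cassert>
#include <cstddef>
#include <cstdlib>

// Hypothetical helper: duration of a 16-bit PCM buffer (2 bytes per sample).
double PcmSeconds(std::size_t bytes, unsigned sampleRate, unsigned channels) {
    assert(sampleRate > 0 && channels > 0);
    return static_cast<double>(bytes) / (2.0 * sampleRate * channels);
}

// Hypothetical helper: largest absolute sample value, 0 (silence) to 32768.
int PeakAmplitude(const char* buffer, std::size_t length) {
    int peak = 0;
    for (std::size_t i = 0; i + 1 < length; i += 2) {
        const int low = static_cast<unsigned char>(buffer[i]);
        const int high = static_cast<unsigned char>(buffer[i + 1]);
        int sample = low | (high << 8);        // Little-endian, 0..65535
        if (sample >= 32768) sample -= 65536;  // Reinterpret as signed
        peak = std::max(peak, std::abs(sample));
    }
    return peak;
}
```

At 32 kHz mono, 64,000 bytes is one second of audio. A peak that stays at 0 suggests the callback is firing but carrying silence.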

### 6. Main Message Loop (CRITICAL!)

**⚠️ WITHOUT THIS, CALLBACKS WON'T FIRE!**

```cpp
#include <windows.h>
#include <thread>
#include <chrono>

int main() {
    // Initialize COM
    CoInitialize(NULL);
    
    // Load config and initialize
    LoadConfig();
    InitMeetingSDK();
    AuthenticateSDK(sdk_jwt);
    
    // CRITICAL: Windows message loop for SDK callbacks
    // SDK uses Windows message pump to dispatch callbacks
    // Without this, callbacks are queued but NEVER fire!
    MSG msg;
    while (!g_exit) {
        // Process all pending Windows messages
        while (PeekMessage(&msg, NULL, 0, 0, PM_REMOVE)) {
            if (msg.message == WM_QUIT) {
                g_exit = true;
                break;
            }
            TranslateMessage(&msg);
            DispatchMessage(&msg);
        }
        
        // Small sleep to avoid busy-waiting
        std::this_thread::sleep_for(std::chrono::milliseconds(100));
    }
    
    // Cleanup
    CleanSDK();
    CoUninitialize();
    
    return 0;
}
```

**Why the message loop is critical**: The SDK delivers async callbacks through Windows COM/messaging. Without a loop that retrieves messages (`PeekMessage()` or `GetMessage()`) and dispatches them, the messages stay queued and the callbacks never execute.

**Symptoms without a message loop**:
- Authentication times out (even with a valid JWT)
- Meeting join times out
- No callback events fire
- The failure looks like a network or auth problem, but the cause is the missing message loop

**See detailed explanation**: [Windows Message Loop Guide](troubleshooting/windows-message-loop.md)
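
When code must wait for a specific callback (for example, auth completion), it should keep pumping while it waits rather than block. A minimal sketch: `PumpUntil` is a hypothetical helper, and `pumpOnce` is assumed to wrap the inner `PeekMessage`/`DispatchMessage` loop on Windows.

```cpp
#include <cassert>
#include <chrono>
#include <functional>
#include <thread>

// Hypothetical helper: drains messages until `done` is true or `timeout` elapses.
// Returns true if the condition was met, false on timeout.
bool PumpUntil(const std::function<void()>& pumpOnce,
               const std::function<bool()>& done,
               std::chrono::milliseconds timeout) {
    assert(pumpOnce != nullptr && done != nullptr);
    const auto deadline = std::chrono::steady_clock::now() + timeout;
    while (true) {
        pumpOnce();  // Gives queued callbacks a chance to run
        if (done()) return true;
        if (std::chrono::steady_clock::now() >= deadline) return false;
        std::this_thread::sleep_for(std::chrono::milliseconds(10));  // Avoid busy-waiting
    }
}
```

With this shape, a timeout is less likely to be a missing loop, so the JWT and network become the next things to check.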

## Common Issues & Solutions

| Issue | Solution |
|-------|----------|
| **Callbacks don't fire / Auth timeout** | Add Windows message loop → [Guide](troubleshooting/windows-message-loop.md) |
| **`uint32_t` / `AudioType` errors** | Fix include order → [Guide](troubleshooting/build-errors.md) |
| **Abstract class error** | Implement all virtual methods → [Guide](references/interface-methods.md) |
| **How to implement [feature]?** | Follow universal pattern → [Guide](concepts/sdk-architecture-pattern.md) |
| **Authentication fails** | Check JWT token & error codes → [Guide](troubleshooting/common-issues.md) |
| **No video frames received** | Call `StartRawRecording()` first → [Guide](examples/raw-video-capture.md) |

**Complete troubleshooting**: [Common Issues Guide](troubleshooting/common-issues.md)

## How to Implement Any Feature

The SDK has **35+ feature controllers** (audio, video, chat, recording, participants, screen sharing, breakout rooms, webinars, Q&A, polling, whiteboard, captions, AI companion, etc.).

**Universal pattern that works for ALL features:**

1. **Get the controller** (singleton):
   ```cpp
   IMeetingAudioController* audioCtrl = meetingService->GetMeetingAudioController();
   IMeetingChatController* chatCtrl = meetingService->GetMeetingChatController();
   // ... 33 more controllers available
   ```

2. **Implement event listener** (observer pattern):
   ```cpp
   class MyAudioListener : public IMeetingAudioCtrlEvent {
       void onUserAudioStatusChange(IList<IUserAudioStatus*>* lst) override {
           // React to audio events
       }
       // ... implement all required methods
   };
   ```

3. **Register and use**:
   ```cpp
   audioCtrl->SetEvent(new MyAudioListener());
   audioCtrl->MuteAudio(userId, true);  // Use feature
   ```

**Complete guide with examples**: [SDK Architecture Pattern](concepts/sdk-architecture-pattern.md)

## Available Examples

| Example | Description |
|---------|-------------|
| **SkeletonDemo** | Minimal join meeting - start here |
| **GetVideoRawData** | Subscribe to raw video streams |
| **GetAudioRawData** | Subscribe to raw audio streams |
| **SendVideoRawData** | Send custom video as virtual camera |
| **SendAudioRawData** | Send custom audio as virtual mic |
| **GetShareRawData** | Capture screen share content |
| **LocalRecording** | Local MP4 recording |
| **ChatDemo** | In-meeting chat functionality |
| **CaptionDemo** | Closed caption/live transcription |
| **BreakoutDemo** | Breakout room management |

## Detailed References

### 🎯 Core Concepts (START HERE!)
- **[concepts/sdk-architecture-pattern.md](concepts/sdk-architecture-pattern.md)** - **Universal pattern for implementing ANY feature** - Understanding this unlocks the entire SDK!

### 📚 Complete Examples
- **[examples/authentication-pattern.md](examples/authentication-pattern.md)** - Complete working authentication with JWT tokens
- **[examples/raw-video-capture.md](examples/raw-video-capture.md)** - YUV420 video capture with detailed format explanation

### 🔧 Troubleshooting Guides
- **[troubleshooting/windows-message-loop.md](troubleshooting/windows-message-loop.md)** - **Why callbacks don't fire** (MOST CRITICAL!)
- **[troubleshooting/build-errors.md](troubleshooting/build-errors.md)** - SDK header dependency issues and fixes
- **[troubleshooting/common-issues.md](troubleshooting/common-issues.md)** - Quick diagnostic workflow and error code tables

### 📖 References
- **[references/interface-methods.md](references/interface-methods.md)** - How to implement ALL required virtual methods
- **[references/windows-reference.md](references/windows-reference.md)** - Dependencies, Visual Studio setup
- **[../references/authorization.md](../references/authorization.md)** - SDK JWT generation
- **[../references/bot-authentication.md](../references/bot-authentication.md)** - Bot token types (ZAK, OBF, JWT)

### 🎨 Feature-Specific Guides
- **[../references/breakout-rooms.md](../references/breakout-rooms.md)** - Programmatic breakout room management
- **[../references/ai-companion.md](../references/ai-companion.md)** - AI Companion controls

## Sample Repositories

| Repository | Description |
|------------|-------------|
| [meetingsdk-windows-raw-recording-sample](https://github.com/zoom/meetingsdk-windows-raw-recording-sample) | Official raw data capture samples |
| [meetingsdk-windows-local-recording-container-sample](https://github.com/zoom/meetingsdk-windows-local-recording-container-sample) | Local recording with Docker |

## Playing Raw Video/Audio Files

Raw YUV/PCM files have no headers - you must specify format explicitly.

### Play Raw YUV Video
```cmd
ffplay -video_size 1280x720 -pixel_format yuv420p -f rawvideo output.yuv
```

### Convert YUV to MP4
```cmd
ffmpeg -video_size 1280x720 -pixel_format yuv420p -f rawvideo -i output.yuv -c:v libx264 output.mp4
```

### Play Raw PCM Audio
```cmd
ffplay -f s16le -ar 32000 -ac 1 audio.pcm
```

### Convert PCM to WAV
```cmd
ffmpeg -f s16le -ar 32000 -ac 1 -i audio.pcm output.wav
```
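
The conversion amounts to prepending a header that records the format. If ffmpeg is not available, a sketch like this builds the standard 44-byte PCM WAV header, assuming 16-bit samples and under 4 GB of data; `MakeWavHeader` is a hypothetical helper.

```cpp
#include <cassert>
#include <cstdint>
#include <vector>

// Hypothetical helper: 44-byte RIFF/WAVE header for 16-bit PCM.
std::vector<std::uint8_t> MakeWavHeader(std::uint32_t dataBytes,
                                        std::uint32_t sampleRate,
                                        std::uint32_t channels) {
    std::vector<std::uint8_t> header;
    auto tag = [&](const char* text) { header.insert(header.end(), text, text + 4); };
    auto le = [&](std::uint32_t value, int byteCount) {  // Little-endian integer
        for (int i = 0; i < byteCount; ++i) {
            header.push_back(static_cast<std::uint8_t>(value >> (8 * i)));
        }
    };
    const std::uint32_t blockAlign = channels * 2;  // Bytes per sample frame

    tag("RIFF"); le(36 + dataBytes, 4); tag("WAVE");
    tag("fmt "); le(16, 4);          // Format chunk size
    le(1, 2);                        // 1 = uncompressed PCM
    le(channels, 2);
    le(sampleRate, 4);
    le(sampleRate * blockAlign, 4);  // Byte rate
    le(blockAlign, 2);
    le(16, 2);                       // Bits per sample
    tag("data"); le(dataBytes, 4);

    assert(header.size() == 44);
    return header;
}
```

Write the header first, then copy `audio.pcm` after it unchanged.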

### Combine Video + Audio
```cmd
ffmpeg -video_size 1280x720 -pixel_format yuv420p -f rawvideo -i output.yuv ^
       -f s16le -ar 32000 -ac 1 -i audio.pcm ^
       -c:v libx264 -c:a aac -shortest output.mp4
```
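
Raw YUV carries no timing, and ffmpeg assumes 25 fps for raw video unless `-framerate` is given before `-i`, so the two streams can drift apart. One rough fix is to estimate the average rate from the file sizes. This sketch assumes both captures cover the same time span, every frame has the same even dimensions, and the audio is 16-bit; `EstimateFrameRate` is a hypothetical helper.

```cpp
#include <cassert>
#include <cstdint>

// Hypothetical helper: average fps = frame count / audio duration.
double EstimateFrameRate(std::uint64_t yuvBytes, std::uint64_t width, std::uint64_t height,
                         std::uint64_t pcmBytes, std::uint64_t sampleRate,
                         std::uint64_t channels) {
    const std::uint64_t frameBytes = width * height * 3 / 2;         // I420 frame size
    const std::uint64_t bytesPerSecond = sampleRate * channels * 2;  // 16-bit samples
    assert(frameBytes > 0 && bytesPerSecond > 0 && pcmBytes > 0);

    const double frames = static_cast<double>(yuvBytes / frameBytes);  // Whole frames only
    const double seconds = static_cast<double>(pcmBytes) / static_cast<double>(bytesPerSecond);
    return frames / seconds;
}
```

For instance, 300 frames at 1280x720 alongside 640,000 bytes of 32 kHz mono audio (10 seconds) gives 30, which would be passed as `-framerate 30`.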

**Key flags:**
| Flag | Description |
|------|-------------|
| `-video_size WxH` | Frame dimensions (e.g., 1280x720) |
| `-pixel_format yuv420p` | I420/YUV420 planar format |
| `-f rawvideo` | Raw video input (no container) |
| `-f s16le` | Signed 16-bit little-endian PCM |
| `-ar 32000` | Sample rate (Zoom uses 32kHz) |
| `-ac 1` | Mono (use `-ac 2` for stereo) |

## Authentication Requirements (2026 Update)

> **Important**: Beginning **March 2, 2026**, apps joining meetings outside their account must be authorized.

Use one of:
- **App Privilege Token (OBF)** - Recommended for bots (`app_privilege_token` in JoinParam)
- **ZAK Token** - Zoom Access Key (`userZAK` in JoinParam)
- **On Behalf Token** - For specific use cases (`onBehalfToken` in JoinParam)
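
Each token type goes into its own join field. A minimal sketch of that mapping: `DemoJoinParam` is a hypothetical stand-in that only mirrors the three field names listed here (assumed to be wide C strings on Windows), and `TokenKind` and `ApplyToken` are not SDK names.

```cpp
#include <cassert>
#include <string>

// Hypothetical stand-in for the token fields of the join parameters.
struct DemoJoinParam {
    const wchar_t* app_privilege_token = nullptr;
    const wchar_t* userZAK = nullptr;
    const wchar_t* onBehalfToken = nullptr;
};

enum class TokenKind { AppPrivilege, Zak, OnBehalf };

// Stores a non-owning pointer, so `token` must outlive the Join() call.
// Returns false for an empty token, such as "zak": "" in config.json.
bool ApplyToken(DemoJoinParam& params, TokenKind kind, const std::wstring& token) {
    if (token.empty()) return false;
    switch (kind) {
        case TokenKind::AppPrivilege: params.app_privilege_token = token.c_str(); return true;
        case TokenKind::Zak:          params.userZAK = token.c_str();             return true;
        case TokenKind::OnBehalf:     params.onBehalfToken = token.c_str();       return true;
    }
    assert(false && "unhandled TokenKind");
    return false;
}
```

Passing a temporary string would leave a dangling pointer, so keep the token in a named variable until `Join()` returns.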

## 📖 Complete Documentation Library

This skill includes comprehensive guides created from real-world debugging:

### 🎯 Start Here
- **[SDK Architecture Pattern](concepts/sdk-architecture-pattern.md)** - Master document: Universal pattern for ANY feature
- **[SKILL.md](SKILL.md)** - Complete navigation guide

### 📚 By Category

**Core Concepts:**
- [SDK Architecture Pattern](concepts/sdk-architecture-pattern.md) - How every feature works (singleton + observer pattern)

**Complete Examples:**
- [Authentication Pattern](examples/authentication-pattern.md) - Working JWT auth with all code
- [Raw Video Capture](examples/raw-video-capture.md) - YUV420 video capture explained

**Troubleshooting:**
- [Windows Message Loop](troubleshooting/windows-message-loop.md) - **CRITICAL**: Why callbacks don't fire
- [Build Errors](troubleshooting/build-errors.md) - SDK header dependency fixes
- [Common Issues](troubleshooting/common-issues.md) - Quick diagnostics & error codes

**References:**
- [Interface Methods](references/interface-methods.md) - All required virtual methods (6 auth + 9 meeting)
- [Windows Reference](references/windows-reference.md) - Platform setup
- [Authorization](../references/authorization.md) - JWT generation
- [Bot Authentication](../references/bot-authentication.md) - Bot token types
- [Breakout Rooms](../references/breakout-rooms.md) - Breakout room API
- [AI Companion](../references/ai-companion.md) - AI features

### 🚨 Most Critical Issues (From Real Debugging)

1. **Callbacks not firing** → Missing Windows message loop (99% of issues)
   - See: [Windows Message Loop Guide](troubleshooting/windows-message-loop.md)

2. **Build errors** → SDK header dependencies (`uint32_t`, `AudioType`, etc.)
   - See: [Build Errors Guide](troubleshooting/build-errors.md)

3. **Abstract class errors** → Missing virtual method implementations
   - See: [Interface Methods Guide](references/interface-methods.md)

### 💡 Key Insight

**Once you learn the 3-step pattern, you can implement ANY of the 35+ features:**
1. Get controller → 2. Implement event listener → 3. Register and use

See: [SDK Architecture Pattern](concepts/sdk-architecture-pattern.md)

## Official Resources

- **Official docs**: https://developers.zoom.us/docs/meeting-sdk/windows/
- **API Reference**: https://marketplacefront.zoom.us/sdk/meeting/windows/annotated.html
- **Developer forum**: https://devforum.zoom.us/
- **SDK download**: https://marketplace.zoom.us/

---

**Documentation Version**: Based on Zoom Windows Meeting SDK v6.7.2.26830

**Need help?** Start with [SKILL.md](SKILL.md) for complete navigation.


## Merged from meeting-sdk/windows/SKILL.md

# Zoom Windows Meeting SDK - Complete Documentation Index

## 🚀 Quick Start Path

**If you're new to the SDK, follow this order:**

1. **Read the architecture pattern** → [concepts/sdk-architecture-pattern.md](concepts/sdk-architecture-pattern.md)
   - This teaches you the universal formula that applies to ALL features
   - Once you understand this, you can implement any feature by reading the `.h` files

2. **Fix build errors** → [troubleshooting/build-errors.md](troubleshooting/build-errors.md)
   - SDK header dependency issues
   - Required include order

3. **Implement authentication** → [examples/authentication-pattern.md](examples/authentication-pattern.md)
   - Complete working JWT authentication code

4. **Fix callback issues** → [troubleshooting/windows-message-loop.md](troubleshooting/windows-message-loop.md)
   - **CRITICAL**: Why callbacks don't fire without Windows message loop
   - This was the hardest issue to diagnose!

5. **Implement virtual methods** → [references/interface-methods.md](references/interface-methods.md)
   - Complete lists of all required methods
   - How to avoid abstract class errors

6. **Capture video (optional)** → [examples/raw-video-capture.md](examples/raw-video-capture.md)
   - YUV420 format explained
   - Complete raw data capture workflow

7. **Troubleshoot any issues** → [troubleshooting/common-issues.md](troubleshooting/common-issues.md)
   - Quick diagnostic checklist
   - Error code tables
   - "If you see X, do Y" reference

---

## 📂 Documentation Structure

```
meeting-sdk/windows/
├── SKILL.md                           # This file - overview and navigation guide
│
├── concepts/                          # Core architectural patterns
│   ├── sdk-architecture-pattern.md   # THE MOST IMPORTANT DOC
│   │                                  # Universal formula for ANY feature
│   ├── singleton-hierarchy.md        # Navigation guide for SDK services
│   │                                  # 4-level deep service tree, when/how
│   ├── custom-ui-architecture.md     # How Custom UI rendering works
│   │                                  # Child HWNDs, D3D, layout, events
│   └── custom-ui-vs-raw-data.md      # SDK-rendered vs self-rendered
│                                      # Decision guide for Custom UI approach
│
├── examples/                          # Complete working code
│   ├── authentication-pattern.md     # JWT auth with full code
│   ├── raw-video-capture.md          # Video capture with YUV420 details
│   │                                  # Recording vs Streaming, permissions
│   ├── custom-ui-video-rendering.md  # Custom UI with video container
│   │                                  # Active speaker + gallery layout
│   ├── breakout-rooms.md             # Complete breakout room guide
│   │                                  # 5 roles, create/manage/join
│   ├── chat.md                       # Send/receive chat messages
│   │                                  # Rich text, threading, file transfer
│   ├── captions-transcription.md     # Live transcription & closed captions
│   │                                  # Multi-language translation
│   ├── local-recording.md            # Local MP4 recording
│   │                                  # Permission flow, encoder monitoring
│   ├── share-raw-data-capture.md     # Screen share raw data capture
│   │                                  # YUV420 frames from shared content
│   ├── send-raw-data.md              # Virtual camera/mic/share
│   │                                  # Send custom video/audio/share
│   └── service-quality.md            # Performance / service quality
│
├── troubleshooting/                   # Problem solving guides
│   ├── windows-message-loop.md       # CRITICAL - Why callbacks fail
│   ├── build-errors.md               # Header dependency fixes + MSBuild
│   └── common-issues.md              # Quick diagnostic workflow
│
└── references/                        # Reference documentation
    ├── interface-methods.md           # Required virtual methods
    │                                  # Auth(6) + Meeting(9) + CustomUI(13)
    ├── windows-reference.md           # Platform setup
    └── deployment.md                  # Deployment notes

meeting-sdk/references/                # Shared references (linked as ../references/)
├── authorization.md                   # JWT generation
├── bot-authentication.md              # Bot token types
├── breakout-rooms.md                  # Breakout room features
└── ai-companion.md                    # AI Companion features
```

---

## 🎯 By Use Case

### I want to build a meeting bot
1. [SDK Architecture Pattern](concepts/sdk-architecture-pattern.md) - Understand the pattern
2. [Authentication Pattern](examples/authentication-pattern.md) - Join meetings
3. [Windows Message Loop](troubleshooting/windows-message-loop.md) - Fix callback issues
4. [Interface Methods](references/interface-methods.md) - Implement callbacks

### I'm getting build errors
1. [Build Errors Guide](troubleshooting/build-errors.md) - SDK header dependencies
2. [Interface Methods](references/interface-methods.md) - Abstract class errors
3. [Common Issues](troubleshooting/common-issues.md) - Linker errors

### I'm getting runtime errors
1. [Windows Message Loop](troubleshooting/windows-message-loop.md) - Callbacks not firing
2. [Authentication Pattern](examples/authentication-pattern.md) - Auth timeout
3. [Common Issues](troubleshooting/common-issues.md) - Error code tables

### I want to build a Custom UI meeting app
1. [Custom UI Architecture](concepts/custom-ui-architecture.md) - How SDK rendering works
2. [SDK-Rendered vs Self-Rendered](concepts/custom-ui-vs-raw-data.md) - Choose your approach
3. [Custom UI Video Rendering](examples/custom-ui-video-rendering.md) - Complete working code
4. [Interface Methods](references/interface-methods.md) - 13 Custom UI virtual methods
5. [Build Errors Guide](troubleshooting/build-errors.md) - Running MSBuild from Git Bash

### I want to capture video/audio
1. [Raw Video Capture](examples/raw-video-capture.md) - Complete video workflow
   - Recording vs Streaming approaches
   - Permission requirements (host, OAuth tokens)
   - Audio PCM capture
2. [Share Raw Data Capture](examples/share-raw-data-capture.md) - Screen share capture
   - Subscribe to RAW_DATA_TYPE_SHARE
   - Handle dynamic resolution
3. [SDK Architecture Pattern](concepts/sdk-architecture-pattern.md) - Controller pattern
4. [Common Issues](troubleshooting/common-issues.md) - No frames received
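
Handling dynamic resolution mostly means not assuming that a frame has the same size as the previous one. Here is a minimal sketch of a YUV420 (I420) frame copy that resizes on demand. `I420Buffer` and its methods are hypothetical helpers, not SDK types, and the sketch assumes tightly packed planes (stride equal to plane width); confirm the real layout in `YUVRawDataI420` for your SDK version.

```cpp
#include <algorithm>
#include <cassert>
#include <cstddef>
#include <cstdint>
#include <vector>

// Hypothetical helper (not an SDK type): owns one contiguous Y + U + V frame.
class I420Buffer {
public:
    // Copies the three planes and returns true if the resolution changed.
    // Assumption: planes are tightly packed (no row padding).
    bool Assign(const std::uint8_t* y, const std::uint8_t* u, const std::uint8_t* v,
                std::size_t width, std::size_t height) {
        assert(y != nullptr && u != nullptr && v != nullptr);

        const std::size_t ySize = width * height;
        // U and V are subsampled 2x in each direction.
        const std::size_t uvSize = (width / 2) * (height / 2);

        const bool resized = (width != width_) || (height != height_);
        if (resized) {
            width_ = width;
            height_ = height;
            data_.resize(ySize + 2 * uvSize);
        }

        // I420 plane order: full-size Y, then U, then V.
        std::copy_n(y, ySize, data_.data());
        std::copy_n(u, uvSize, data_.data() + ySize);
        std::copy_n(v, uvSize, data_.data() + ySize + uvSize);
        return resized;
    }

    const std::vector<std::uint8_t>& Data() const { return data_; }

private:
    std::size_t width_ = 0;
    std::size_t height_ = 0;
    std::vector<std::uint8_t> data_;
};
```

A 1280x720 frame needs 921,600 + 2 x 230,400 = 1,382,400 bytes. The `true` return value is the cue to reconfigure anything downstream (encoder, file writer) that depends on frame size.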

### I want to use breakout rooms
1. [Breakout Rooms Guide](examples/breakout-rooms.md) - Complete breakout room workflow
   - 5 roles: Creator, Admin, Data, Assistant, Attendee
   - Create, configure, manage, join/leave rooms
2. [Common Issues](troubleshooting/common-issues.md) - Breakout room error codes

### I want to implement chat
1. [Chat Guide](examples/chat.md) - Send/receive messages
   - Rich text formatting (bold, italic, links)
   - Private messages and threading
   - File transfer events

### I want to use live transcription
1. [Captions & Transcription Guide](examples/captions-transcription.md) - Live transcription
   - Automatic speech-to-text
   - Multi-language translation
   - Manual closed captions (host feature)

### I want to record meetings
1. [Local Recording Guide](examples/local-recording.md) - Local MP4 recording
   - Permission request workflow
   - zTscoder.exe encoder monitoring
   - Gallery view vs active speaker

### I want to implement a specific feature
1. [SDK Architecture Pattern](concepts/sdk-architecture-pattern.md) - **START HERE!**
2. Find the controller's getter in `SDK/x64/h/meeting_service_interface.h`
3. Find the controller's header in `SDK/x64/h/meeting_service_components/`
4. Follow the universal pattern: Get controller → Implement listener → Register and use

### I want to understand the SDK architecture
1. [SDK Architecture Pattern](concepts/sdk-architecture-pattern.md) - Complete architecture overview
2. [Singleton Hierarchy](concepts/singleton-hierarchy.md) - Navigate the service tree (4 levels)
3. [Interface Methods](references/interface-methods.md) - Event listener pattern
4. [Authentication Pattern](examples/authentication-pattern.md) - Service pattern

---

## 🔥 Most Critical Documents

### 1. SDK Architecture Pattern (⭐ MASTER DOCUMENT)
**[concepts/sdk-architecture-pattern.md](concepts/sdk-architecture-pattern.md)**

Read this document first. It teaches the universal 3-step pattern:
1. Get controller (singleton pattern)
2. Implement event listener (observer pattern)
3. Register and use

Once you understand this pattern, you can implement **any of the 35+ features** by reading the relevant SDK header.

**Key insight**: The architecture is consistent across features. The controller, listener interface, and method names change; the three steps do not.
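
The three steps can be sketched without the SDK installed. Every name below (`MeetingService`, `FeatureController`, `IFeatureEvent`, `FeatureListener`, `UseFeature`, and their methods) is a hypothetical stand-in, not the SDK's API; take the real names from the headers. The stand-in also calls the listener synchronously, whereas the SDK delivers callbacks through the Windows message pump.

```cpp
#include <cassert>
#include <string>
#include <vector>

// Hypothetical stand-in for an SDK event interface (observer).
class IFeatureEvent {
public:
    virtual ~IFeatureEvent() = default;
    virtual void onStatusChanged(const std::string& status) = 0;
};

// Hypothetical stand-in for a feature controller.
class FeatureController {
public:
    void SetEvent(IFeatureEvent* listener) { listener_ = listener; }  // non-owning
    void Start() {
        // Simplification: notifies synchronously instead of via a message queue.
        if (listener_ != nullptr) listener_->onStatusChanged("started");
    }

private:
    IFeatureEvent* listener_ = nullptr;
};

// Hypothetical stand-in for the meeting service, which owns the controller.
class MeetingService {
public:
    FeatureController* GetFeatureController() { return &controller_; }

private:
    FeatureController controller_;
};

// Step 2: implement the event listener.
class FeatureListener : public IFeatureEvent {
public:
    void onStatusChanged(const std::string& status) override { events.push_back(status); }
    std::vector<std::string> events;
};

bool UseFeature(MeetingService& service, FeatureListener& listener) {
    // Step 1: get the controller; the service returns the same instance each time.
    FeatureController* controller = service.GetFeatureController();
    if (controller == nullptr) return false;
    assert(controller == service.GetFeatureController());

    // Step 3: register first so no event is missed, then use the feature.
    controller->SetEvent(&listener);
    controller->Start();
    return true;
}
```

Because the controller in this sketch stores a non-owning pointer, the listener has to outlive its registration; passing it in by reference keeps that lifetime with the caller.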

---

### 2. Windows Message Loop (⚠️ MOST COMMON ISSUE)
**[troubleshooting/windows-message-loop.md](troubleshooting/windows-message-loop.md)**

99% of "callbacks not firing" issues are caused by missing Windows message loop. This document explains:
- Why SDK requires `PeekMessage()` loop
- How to implement it correctly
- How to diagnose callback issues

**This was the hardest bug to find during development** (took ~2 hours).
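
A minimal sketch of waiting for a callback while keeping the message queue moving. `PeekMessage`, `TranslateMessage`, and `DispatchMessage` are standard Win32 calls; `PumpPendingMessages`, `PumpUntil`, and the 10 ms sleep are illustrative choices, not SDK API. The sketch assumes it runs on the thread that initialized the SDK, and it does not treat `WM_QUIT` specially.

```cpp
#ifdef _WIN32
#include <windows.h>
#endif
#include <cassert>
#include <chrono>
#include <functional>
#include <thread>

// Hypothetical helper: dispatches every message currently queued for this thread.
// Compiles to a no-op on non-Windows platforms.
void PumpPendingMessages() {
#ifdef _WIN32
    MSG msg;
    while (PeekMessage(&msg, nullptr, 0, 0, PM_REMOVE)) {
        TranslateMessage(&msg);
        DispatchMessage(&msg);
    }
#endif
}

// Hypothetical helper: pumps messages until done() is true (returns true)
// or the timeout expires (returns false).
// Assumption: called on the thread that initialized the SDK.
bool PumpUntil(const std::function<bool()>& done, std::chrono::milliseconds timeout) {
    assert(done != nullptr);
    const auto deadline = std::chrono::steady_clock::now() + timeout;
    while (!done()) {
        if (std::chrono::steady_clock::now() >= deadline) return false;
        PumpPendingMessages();
        // Short sleep (illustrative value) so the loop does not spin a CPU core.
        std::this_thread::sleep_for(std::chrono::milliseconds(10));
    }
    return true;
}
```

Typical use is to set a flag in the authentication callback and pass a lambda that reads it, for example `PumpUntil([&] { return authDone; }, std::chrono::seconds(30))` with a hypothetical `authDone` flag. The same loop without `PumpPendingMessages()` would leave queued callbacks undelivered and time out.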

---

### 3. Build Errors Guide
**[troubleshooting/build-errors.md](troubleshooting/build-errors.md)**

Several SDK headers omit includes they depend on, which causes build errors. This document provides:
- Required include order
- Missing `<cstdint>` fix
- Missing `AudioType` fix
- Missing `YUVRawDataI420` fix
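
Taken together, these fixes might look like the include block below. This is a sketch that assumes `SDK/x64/h` is on the include path; the `rawdata/` subfolder, the `zoom_sdk.h` entry header, and `zoom_sdk_raw_data_def.h` as the header that defines `YUVRawDataI420` are assumptions to check against your SDK copy and the guide.

```cpp
#include <windows.h>  // 1. Always first
#include <cstdint>    // 2. Fixed-width integer types the SDK headers use without including

#include "zoom_sdk.h"  // Assumed entry header
#include "meeting_service_interface.h"

// AudioType fix: the participants header does not include the audio header itself.
#include "meeting_service_components/meeting_audio_interface.h"
#include "meeting_service_components/meeting_participants_ctrl_interface.h"

// YUVRawDataI420 fix: the renderer header only forward-declares the class.
#include "zoom_sdk_raw_data_def.h"               // Assumed location of the full definition
#include "rawdata/rawdata_renderer_interface.h"  // Assumed subfolder
```

Keeping this block in one shared or precompiled header means the order only has to be right in one place.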

---

## 📊 By Document Type

### Concepts (Why and How)
- [SDK Architecture Pattern](concepts/sdk-architecture-pattern.md) - Universal implementation pattern
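- [Singleton Hierarchy](concepts/singleton-hierarchy.md) - Navigation guide for SDK services (4 levels deep)
- [Custom UI Architecture](concepts/custom-ui-architecture.md) - How Custom UI rendering works
- [SDK-Rendered vs Self-Rendered](concepts/custom-ui-vs-raw-data.md) - Decision guide for the Custom UI approach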

### Examples (Complete Working Code)
- [Authentication Pattern](examples/authentication-pattern.md) - JWT authentication
- [Raw Video Capture](examples/raw-video-capture.md) - Video capture with YUV420, recording vs streaming
- [Custom UI Video Rendering](examples/custom-ui-video-rendering.md) - SDK-rendered video containers
- [Breakout Rooms](examples/breakout-rooms.md) - Create, manage, join breakout rooms
- [Chat](examples/chat.md) - Send/receive messages with rich formatting
- [Captions & Transcription](examples/captions-transcription.md) - Live transcription and closed captions
- [Local Recording](examples/local-recording.md) - Local MP4 recording with permission flow
- [Share Raw Data Capture](examples/share-raw-data-capture.md) - Screen share raw data capture
- [Send Raw Data](examples/send-raw-data.md) - Virtual camera, microphone, and share
- [Service Quality](examples/service-quality.md) - Performance / service quality

### Troubleshooting (Problem Solving)
- [Windows Message Loop](troubleshooting/windows-message-loop.md) - Callback issues
- [Build Errors](troubleshooting/build-errors.md) - Compilation issues
- [Common Issues](troubleshooting/common-issues.md) - Quick diagnostics

### References (Lookup Information)
- [Interface Methods](references/interface-methods.md) - Required virtual methods
- [Windows Reference](references/windows-reference.md) - Platform setup
- [Deployment](references/deployment.md) - Deployment notes
- [Authorization](../references/authorization.md) - JWT generation
- [Bot Authentication](../references/bot-authentication.md) - Bot tokens
- [Breakout Rooms](../references/breakout-rooms.md) - Breakout room API
- [AI Companion](../references/ai-companion.md) - AI features

---

## 💡 Key Learnings from Real Debugging

These documents came out of debugging a non-functional Zoom SDK sample. The key insights:

### Critical Discoveries

1. **Windows Message Loop is MANDATORY**
   - The SDK delivers callbacks through the Windows message pump
   - Without a message loop, callbacks are queued but never fire
   - This shows up as an "authentication timeout" even with a valid JWT
   - See: [Windows Message Loop Guide](troubleshooting/windows-message-loop.md)

2. **SDK Headers Have Dependency Bugs**
   - Missing `#include <cstdint>` in SDK headers
   - `meeting_participants_ctrl_interface.h` doesn't include `meeting_audio_interface.h`
   - `rawdata_renderer_interface.h` only forward-declares `YUVRawDataI420`
   - See: [Build Errors Guide](troubleshooting/build-errors.md)

3. **Include Order is CRITICAL**
   - `<windows.h>` must be FIRST
   - `<cstdint>` must be SECOND
   - Then the SDK headers, each one after the headers it depends on
   - See: [Build Errors Guide](troubleshooting/build-errors.md)

4. **ALL Virtual Methods Must Be Implemented**
   - Including WIN32-conditional methods
   - SDK v6.7.2 requires 6 auth methods + 9 meeting methods
   - Different versions have different requirements
   - See: [Interface Methods Guide](references/interface-methods.md)

5. **The Architecture is Consistent**
   - Every feature follows the same 3-step pattern
   - Controllers are singletons
   - Event listeners use the observer pattern
   - Once you learn the pattern, you can implement any feature
   - See: [SDK Architecture Pattern](concepts/sdk-architecture-pattern.md)
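
The "implement ALL virtual methods" rule is ordinary C++: a listener that skips one pure virtual method stays abstract and cannot be instantiated. The sketch below uses a hypothetical interface (`IAuthEventStandIn` and its methods are not SDK names) to show one way to mirror a WIN32-conditional method and catch omissions at compile time.

```cpp
#include <type_traits>

// Hypothetical stand-in for an SDK listener interface.
class IAuthEventStandIn {
public:
    virtual ~IAuthEventStandIn() = default;
    virtual void onAuthResult(int code) = 0;
    virtual void onLogout() = 0;
#if defined(WIN32)
    // Exists only when WIN32 is defined, so it is easy to overlook.
    virtual void onWindowsOnlyEvent(int status) = 0;
#endif
};

// Omits onLogout(), so the class remains abstract.
class PartialListener : public IAuthEventStandIn {
public:
    void onAuthResult(int /*code*/) override {}
};

// Overrides everything; empty bodies are enough for events you ignore.
class CompleteListener : public IAuthEventStandIn {
public:
    void onAuthResult(int /*code*/) override {}
    void onLogout() override {}
#if defined(WIN32)
    // Same guard as the interface, so `override` is valid in both configurations.
    void onWindowsOnlyEvent(int /*status*/) override {}
#endif
};

static_assert(std::is_abstract<PartialListener>::value,
              "a missing override leaves the listener abstract");
static_assert(!std::is_abstract<CompleteListener>::value,
              "listener is missing an override for this interface version");
```

Placing the second `static_assert` next to each listener reports a newly required method at the class itself after an SDK upgrade, and `override` flags methods that were renamed or removed.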

---

## 🎓 Learning Path by Skill Level

### Beginner (Never used Zoom SDK)
1. Read [SDK Architecture Pattern](concepts/sdk-architecture-pattern.md) to understand the overall design
2. Follow [Authentication Pattern](examples/authentication-pattern.md) to join your first meeting
3. Reference [Common Issues](troubleshooting/common-issues.md) when you hit problems

### Intermediate (Familiar with SDK basics)
1. Work through [SDK Architecture Pattern](concepts/sdk-architecture-pattern.md) in depth - implement multiple features
2. Learn [Raw Video Capture](examples/raw-video-capture.md) for media processing
3. Use [Interface Methods](references/interface-methods.md) as a reference

### Advanced (Building production bots)
1. Study [SDK Architecture Pattern](concepts/sdk-architecture-pattern.md) - learn to implement ANY feature
2. Master [Windows Message Loop](troubleshooting/windows-message-loop.md) - understand async callback flow
3. Reference SDK headers directly using the universal pattern

---

## 🔍 How to Find What You Need

### "My code won't compile"
→ [Build Errors Guide](troubleshooting/build-errors.md)

### "Authentication times out"
→ [Windows Message Loop](troubleshooting/windows-message-loop.md)

### "Callbacks never fire"
→ [Windows Message Loop](troubleshooting/windows-message-loop.md)

### "Abstract class error"
→ [Interface Methods](references/interface-methods.md)

### "How do I implement [feature]?"
→ [SDK Architecture Pattern](concepts/sdk-architecture-pattern.md)

### "How do I join a meeting?"
→ [Authentication Pattern](examples/authentication-pattern.md)

### "How do I capture video?"
→ [Raw Video Capture](examples/raw-video-capture.md)

### "What does this error code mean?"
→ [Common Issues](troubleshooting/common-issues.md) - Comprehensive error code tables (SDKERR, AUTHRET, Login, BO, Phone, OBF)

### "How do I use breakout rooms?"
→ [Breakout Rooms Guide](examples/breakout-rooms.md)

### "How does the SDK work?"
→ [SDK Architecture Pattern](concepts/sdk-architecture-pattern.md)

### "How do I navigate to a specific controller/feature?"
→ [Singleton Hierarchy](concepts/singleton-hierarchy.md)

### "How do I send/receive chat messages?"
→ [Chat Guide](examples/chat.md)

### "How do I use live transcription?"
→ [Captions & Transcription Guide](examples/captions-transcription.md)

### "How do I record locally?"
→ [Local Recording Guide](examples/local-recording.md)

### "How do I capture screen share?"
→ [Share Raw Data Capture](examples/share-raw-data-capture.md)

---

## 📝 Document Version

All documents are based on **Zoom Windows Meeting SDK v6.7.2.26830**.

Different SDK versions may have:
- Different required callback methods
- Different error codes
- Different API behavior

If using a different version, use `grep "= 0" SDK/x64/h/*.h` to verify required methods.

---

Remember: The [SDK Architecture Pattern](concepts/sdk-architecture-pattern.md) is the fastest way to understand how the Windows Meeting SDK fits together. Read it first if you are debugging custom UI or event flow issues.

## Operations

- [RUNBOOK.md](RUNBOOK.md) - 5-minute preflight and debugging checklist.
