# Custom UI Architecture — How It Actually Works

> **Skill**: Zoom Meeting SDK (Windows)  
> **Category**: Concepts  
> **Prerequisite**: [SDK Architecture Pattern](sdk-architecture-pattern.md)

## Overview

Custom UI mode lets you create your OWN meeting window instead of using the SDK's default meeting UI. The SDK renders video into your window (with Direct3D, or GDI as a fallback), while you control layout, window management, and all other UI elements.

**This is NOT "HWND hijacking."** The SDK creates child windows inside your parent window and renders into those using its own D3D pipeline. Your window and WndProc remain untouched.

## Enabling Custom UI Mode

Set `ENABLE_CUSTOMIZED_UI_FLAG` during SDK initialization:

```cpp
InitParam initParam;
initParam.strWebDomain = L"https://zoom.us";
initParam.emLanguageID = LANGUAGE_English;

// CRITICAL: Enable Custom UI mode
initParam.obConfigOpts.optionalFeatures = ENABLE_CUSTOMIZED_UI_FLAG;

SDKError err = InitSDK(initParam);
if (err != SDKERR_SUCCESS) {
    // Initialization failed: do not call any other SDK API
}
```

Without this flag, the SDK creates its own default meeting window. With it, the SDK creates NO UI — you must provide everything.

## Internal Architecture

```
Your Window (WS_OVERLAPPEDWINDOW): you own this, your WndProc
  |
  +-- [SDK Child HWND]: created internally by CreateVideoContainer()
  |    |   - SDK owns the WndProc
  |    |   - D3D11 swap chain bound to this child HWND
  |    |   - Composites all video onto one surface
  |    |
  |    +-- VideoElement: Active   (logical RECT region, NOT a window)
  |    +-- VideoElement: Normal0  (logical RECT region, NOT a window)
  |    +-- VideoElement: Normal1  (logical RECT region, NOT a window)
  |    +-- ...
  |
  +-- [SDK Child HWND for Share]: created by CreateShareRender()
           - Separate D3D surface for screen share content
           - Requires HandleWindowsMoveMsg() for DWM resync
```

### Key architectural facts

1. **`CreateVideoContainer(hParentWnd, rc)`** — SDK creates a **child HWND** inside your parent. You never see or manage this child HWND directly.

2. **Video elements are NOT separate windows** — they are **logical render regions** within a single D3D surface. `SetPos(RECT)` tells the SDK's compositor where to place each video texture within the container.

3. **Your app does ZERO rendering** — no `WM_PAINT`, no GDI calls, no `BitBlt`. The SDK handles 100% of video drawing internally.
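
The "logical region" idea can be modeled in a few lines. This is a mental model only, not the SDK's compositor: `Rect`, `Element`, and `Composite` are hypothetical names, and each character stands in for a pixel.

```cpp
#include <algorithm>
#include <cassert>
#include <string>
#include <vector>

// Hypothetical stand-in for Win32 RECT (right and bottom are exclusive).
struct Rect { int left, top, right, bottom; };

// Hypothetical model of a video element: a region plus content, no window handle.
struct Element { Rect pos; char pixel; };

// Draws every element onto ONE shared surface, clipped to the surface bounds.
std::vector<std::string> Composite(int width, int height,
                                   const std::vector<Element>& elements) {
    assert(width >= 0 && height >= 0);
    std::vector<std::string> surface(height, std::string(width, '.'));
    for (const Element& e : elements) {
        for (int y = std::max(0, e.pos.top); y < std::min(height, e.pos.bottom); ++y) {
            for (int x = std::max(0, e.pos.left); x < std::min(width, e.pos.right); ++x) {
                surface[y][x] = e.pixel;
            }
        }
    }
    return surface;
}
```

In this model, moving an element only changes its `pos`; no window is created, moved, or resized.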

## Rendering Technology

The SDK supports multiple rendering backends, configurable via `InitParam.renderOpts.videoRenderMode`:

```cpp
enum ZoomSDKVideoRenderMode {
    ZoomSDKVideoRenderMode_None = 0,        // Default (behaves as Auto)
    ZoomSDKVideoRenderMode_Auto,            // SDK selects the backend
    ZoomSDKVideoRenderMode_D3D11EnableFLIP, // D3D11 with DXGI flip model (best)
    ZoomSDKVideoRenderMode_D3D11,           // D3D11 standard
    ZoomSDKVideoRenderMode_D3D9,            // D3D9 fallback
    ZoomSDKVideoRenderMode_GDI,             // GDI software fallback (VMs)
};
```

**Hierarchy**: D3D11 FLIP > D3D11 > D3D9 > GDI

The D3D11 FLIP model uses `DXGI_SWAP_EFFECT_FLIP_SEQUENTIAL` — this requires a dedicated child HWND (further confirming the child window architecture).
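
If video fails to display on a particular machine, one option is to step down this order the next time you fill in `InitParam.renderOpts.videoRenderMode`. A minimal sketch, assuming your app stores the last mode it tried: `NextFallback` is a hypothetical helper, and the enum is copied locally so the block compiles alone.

```cpp
#include <cassert>

// Local copy of the enum so this sketch builds without the SDK headers.
enum ZoomSDKVideoRenderMode {
    ZoomSDKVideoRenderMode_None = 0,
    ZoomSDKVideoRenderMode_Auto,
    ZoomSDKVideoRenderMode_D3D11EnableFLIP,
    ZoomSDKVideoRenderMode_D3D11,
    ZoomSDKVideoRenderMode_D3D9,
    ZoomSDKVideoRenderMode_GDI,
};

// Hypothetical helper: returns the next mode to try after `failed`.
ZoomSDKVideoRenderMode NextFallback(ZoomSDKVideoRenderMode failed) {
    switch (failed) {
        case ZoomSDKVideoRenderMode_None:  // After None/Auto, start
        case ZoomSDKVideoRenderMode_Auto:  // at the top of the order
            return ZoomSDKVideoRenderMode_D3D11EnableFLIP;
        case ZoomSDKVideoRenderMode_D3D11EnableFLIP:
            return ZoomSDKVideoRenderMode_D3D11;
        case ZoomSDKVideoRenderMode_D3D11:
            return ZoomSDKVideoRenderMode_D3D9;
        case ZoomSDKVideoRenderMode_D3D9:
        case ZoomSDKVideoRenderMode_GDI:   // GDI is the last resort
            return ZoomSDKVideoRenderMode_GDI;
    }
    assert(false && "unknown render mode");
    return ZoomSDKVideoRenderMode_GDI;
}
```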

## Why onWindowMsgNotification Exists

The SDK's child HWND has its own WndProc that **receives the input messages** for the video area, so your parent window's WndProc does not get those mouse and keyboard events. The SDK forwards the following messages back to you through `onWindowMsgNotification`:

```
Forwarded messages:
  WM_MOUSEMOVE, WM_MOUSEENTER, WM_MOUSELEAVE,
  WM_LBUTTONDOWN, WM_LBUTTONUP, WM_RBUTTONUP,
  WM_LBUTTONDBLCLK, WM_KEYDOWN
```

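To react to clicks on the video (e.g., clicking a participant to select them), handle them in `onWindowMsgNotification`, not in your parent WndProc. Note that `WM_MOUSEENTER` is not defined in the standard Win32 headers, so check how your SDK version exposes it before switching on it.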
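
Because elements are only rectangles, selecting a participant comes down to a hit test against the rectangles you passed to `SetPos`. A minimal sketch that takes the message ID and the click position in container-client coordinates; `Rect`, `Tile`, and `HitTestClick` are hypothetical names.

```cpp
#include <cassert>
#include <vector>

// Hypothetical stand-in for Win32 RECT (right and bottom are exclusive).
struct Rect { int left, top, right, bottom; };

// Hypothetical record of what the app placed where.
struct Tile { Rect pos; unsigned int userId; };

constexpr unsigned int kWmLButtonUp = 0x0202;  // Win32 WM_LBUTTONUP

// Returns the clicked tile, or nullptr for other messages or empty space.
// x and y are relative to the container's client area, like the SetPos rectangles.
const Tile* HitTestClick(unsigned int msg, int x, int y,
                         const std::vector<Tile>& tiles) {
    if (msg != kWmLButtonUp) return nullptr;

    // Search last-to-first so a later tile wins where tiles overlap.
    for (auto it = tiles.rbegin(); it != tiles.rend(); ++it) {
        const Rect& r = it->pos;
        assert(r.left <= r.right && r.top <= r.bottom);
        if (x >= r.left && x < r.right && y >= r.top && y < r.bottom) return &*it;
    }
    return nullptr;
}
```

Update the tile list wherever you call `SetPos`, so hit testing always matches what is on screen.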

## Why HandleWindowsMoveMsg() Exists (Share Render Only)

```cpp
// On ICustomizedShareRender only
virtual SDKError HandleWindowsMoveMsg() = 0;
```

With Direct3D, the swap chain's output reaches the screen through DWM (Desktop Window Manager) composition, which depends on the window's screen position. When the parent window moves:

1. The child HWND moves with it automatically
2. BUT the presented D3D surface may not be updated for the new position immediately
3. This can cause "ghost frame" / "stale composition" artifacts

Calling `HandleWindowsMoveMsg()` notifies the SDK of the move so it can present again at the new coordinates.

**This method exists only on `ICustomizedShareRender`**, not on `ICustomizedVideoContainer`. The video container likely handles moves internally, or uses a presentation path (such as the FLIP model) that avoids the issue.
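
One way to wire this up is to forward `WM_MOVE` from your WndProc to the share render. A minimal sketch, assuming `WM_MOVE` is the right trigger; `ShareRenderStub` is a hypothetical stand-in for `ICustomizedShareRender`, and `ForwardWindowMove` is a hypothetical helper.

```cpp
#include <cassert>

constexpr unsigned int kWmMove = 0x0003;  // Win32 WM_MOVE

// Hypothetical stand-in for ICustomizedShareRender; counts resync requests.
struct ShareRenderStub {
    int resyncCount = 0;
    void HandleWindowsMoveMsg() { ++resyncCount; }
};

// Hypothetical helper to call from your WndProc for each message.
// Returns true if the move was forwarded to the share render.
bool ForwardWindowMove(unsigned int msg, ShareRenderStub* share) {
    if (msg != kWmMove || share == nullptr) return false;  // No share render yet
    share->HandleWindowsMoveMsg();
    return true;
}

void Example() {
    ShareRenderStub share;
    ForwardWindowMove(kWmMove, &share);
    ForwardWindowMove(kWmMove, nullptr);  // Ignored safely
    assert(share.resyncCount == 1);
}
```

Forward the message from the top-level window: a child window does not receive `WM_MOVE` when only its parent moves on screen.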

## HasLicense() Check

The `ICustomizedUIMgr` interface has a `HasLicense()` method. The official SDK demo checks it as a hard gate:

```cpp
SDKError err = m_pCustomUIMgr->HasLicense();
if (err != SDKERR_SUCCESS) {
    // Demo aborts here
}
```

In practice, modern SDK licenses may include Custom UI by default. It's safe to log a warning but continue if it fails — the SDK will return errors on actual API calls if the license is truly missing.
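
The warn-and-continue approach might look like this sketch. `ManagerStub` and `StartCustomUI` are hypothetical, the error type is reduced to success or failure, and `CreateVideoContainer` drops its real parameters for brevity.

```cpp
#include <cassert>
#include <string>
#include <vector>

// Hypothetical stand-in for ICustomizedUIMgr; true means SDKERR_SUCCESS.
struct ManagerStub {
    bool licenseCheckOk;
    bool createOk;
    bool HasLicense() const { return licenseCheckOk; }
    bool CreateVideoContainer() const { return createOk; }  // Parameters omitted
};

// Hypothetical helper: soft gate on the license check, hard gate on the real call.
bool StartCustomUI(const ManagerStub& mgr, std::vector<std::string>& log) {
    if (!mgr.HasLicense()) {
        log.push_back("warning: HasLicense() failed, continuing");
    }
    if (!mgr.CreateVideoContainer()) {
        log.push_back("error: CreateVideoContainer() failed");
        return false;
    }
    return true;
}

void Example() {
    std::vector<std::string> log;
    const bool started = StartCustomUI(ManagerStub{false, true}, log);
    assert(started && log.size() == 1);  // Warned once, still started
    (void)started;
}
```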

## Custom UI Object Lifecycle

### Creation order (during meeting connect):
1. `CreateCustomizedUIMgr(&pMgr)` — global, creates the manager
2. `pMgr->SetEvent(&listener)` — register for destroy notifications
3. `pMgr->CreateVideoContainer(&pContainer, hParentWnd, rc)` — creates the rendering surface
4. `pContainer->SetEvent(&containerListener)` — register for layout/render events
5. `pContainer->Show()` / `SetBkColor()` — configure appearance
6. `pContainer->CreateVideoElement(&pElement, type)` — create render slots

### Destruction order (when meeting ends):
1. `pContainer->DestroyAllVideoElement()` — remove all render slots
2. `pMgr->DestroyVideoContainer(pContainer)` — destroy the rendering surface
3. `pMgr->DestroyShareRender(pShareRender)` — destroy share render if created
4. `DestroyCustomizedUIMgr(pMgr)` — global cleanup

**Important:** The SDK may also destroy containers and share renders on its own (e.g., when the meeting ends). `ICustomizedUIMgrEvent` provides the `onVideoContainerDestroyed` and `onShareRenderDestroyed` callbacks so you can null out your pointers and avoid destroying the same object twice.
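
The destruction order and the SDK-initiated case can be combined in one RAII owner. A minimal sketch using stubs that only record calls: `Container`, `ShareRender`, `Manager`, `CustomUISession`, and `g_calls` are hypothetical, and the callbacks pass the destroyed object's pointer.

```cpp
#include <cassert>
#include <string>
#include <utility>
#include <vector>

std::vector<std::string> g_calls;  // Hypothetical call log for the stubs

// Hypothetical stand-ins for the SDK interfaces.
struct Container {
    void DestroyAllVideoElement() { g_calls.push_back("DestroyAllVideoElement"); }
};
struct ShareRender {};
struct Manager {
    void DestroyVideoContainer(Container*) { g_calls.push_back("DestroyVideoContainer"); }
    void DestroyShareRender(ShareRender*) { g_calls.push_back("DestroyShareRender"); }
};
void DestroyCustomizedUIMgr(Manager*) { g_calls.push_back("DestroyCustomizedUIMgr"); }

class CustomUISession {
public:
    CustomUISession(Manager* mgr, Container* container, ShareRender* share)
        : mgr_(mgr), container_(container), share_(share) { assert(mgr_ != nullptr); }
    ~CustomUISession() { Teardown(); }
    CustomUISession(const CustomUISession&) = delete;
    CustomUISession& operator=(const CustomUISession&) = delete;

    // The SDK passes the pointer of the object it destroyed.
    void onVideoContainerDestroyed(Container* c) { if (c == container_) container_ = nullptr; }
    void onShareRenderDestroyed(ShareRender* s) { if (s == share_) share_ = nullptr; }

    // Safe to call more than once; skips anything already gone.
    void Teardown() {
        if (Container* c = std::exchange(container_, nullptr)) {
            c->DestroyAllVideoElement();
            mgr_->DestroyVideoContainer(c);
        }
        if (ShareRender* s = std::exchange(share_, nullptr)) mgr_->DestroyShareRender(s);
        if (Manager* m = std::exchange(mgr_, nullptr)) DestroyCustomizedUIMgr(m);
    }

private:
    Manager* mgr_;
    Container* container_;
    ShareRender* share_;
};
```

`std::exchange` clears each member before the destroy call, so a callback fired during teardown finds nothing left to clear.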

## Video Element Types

### Active Speaker Element (`VideoRenderElement_ACTIVE`)
- Auto-follows whoever is currently speaking
- No need to subscribe to a specific user
- Call `Start()` to begin, `Stop()` to pause

```cpp
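IVideoRenderElement* pElement = nullptr;
pContainer->CreateVideoElement(&pElement, VideoRenderElement_ACTIVE);
// The cast yields nullptr if creation failed or the type does not match
IActiveVideoRenderElement* pActive = dynamic_cast<IActiveVideoRenderElement*>(pElement);
if (pActive) {
    pActive->SetPos(rect);  // rect is relative to the container's client area
    pActive->Show();
    pActive->Start();       // Begin following the active speaker
}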
```

### Normal Element (`VideoRenderElement_NORMAL`)
- Shows a specific participant's video
- Must call `Subscribe(userId)` to bind it to a user
- Set resolution with `SetResolution()`

```cpp
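IVideoRenderElement* pElement = nullptr;
pContainer->CreateVideoElement(&pElement, VideoRenderElement_NORMAL);
// The cast yields nullptr if creation failed or the type does not match
INormalVideoRenderElement* pNormal = dynamic_cast<INormalVideoRenderElement*>(pElement);
if (pNormal) {
    pNormal->Subscribe(userId);  // Bind this element to one participant
    pNormal->SetResolution(VideoRenderResolution_360p);
    pNormal->SetPos(rect);       // rect is relative to the container's client area
    pNormal->Show();
}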
```

### Preview Element (`VideoRenderElement_PREVIEW`)
- Shows the local camera preview before joining
- Used for pre-meeting camera setup

## Layout Management

Video element positions are **RECTs relative to the container's client area**, not screen coordinates.
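
If you start from screen coordinates, subtract the container's on-screen origin first. A minimal sketch; `Point`, `Rect`, and `ScreenToContainer` are hypothetical names.

```cpp
#include <cassert>

// Hypothetical stand-ins for Win32 POINT and RECT.
struct Point { int x, y; };
struct Rect { int left, top, right, bottom; };

// containerOrigin: container client (0,0) in screen coordinates.
Rect ScreenToContainer(const Rect& screen, Point containerOrigin) {
    assert(screen.left <= screen.right && screen.top <= screen.bottom);
    const int dx = containerOrigin.x;
    const int dy = containerOrigin.y;
    return {screen.left - dx, screen.top - dy, screen.right - dx, screen.bottom - dy};
}
```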

When the container receives `onLayoutNotification(RECT wnd_client_rect)`, you should recalculate and re-apply all element positions:

```cpp
void OnLayoutNotification(RECT clientRect) {
    int width = clientRect.right - clientRect.left;
    int height = clientRect.bottom - clientRect.top;

    // Active speaker: top 70%
    RECT activeRect = { 0, 0, width, (int)(height * 0.7) };
    pActiveElement->SetPos(activeRect);

    // Gallery: bottom 30%, evenly split horizontally
    int galleryTop = (int)(height * 0.7);
    int elemWidth = width / galleryCount;
    for (int i = 0; i < galleryCount; i++) {
        RECT r = { i * elemWidth, galleryTop, (i+1) * elemWidth, height };
        normalElements[i]->SetPos(r);
    }
}
```
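
The tile arithmetic can be moved into a pure function and unit-tested without the SDK. A minimal sketch; `SplitEdges` is a hypothetical helper that returns the `count + 1` tile boundaries.

```cpp
#include <cassert>
#include <vector>

// Hypothetical helper: tile i spans [edges[i], edges[i + 1]).
// Returns an empty vector when there are no tiles.
std::vector<int> SplitEdges(int width, int count) {
    assert(width >= 0);
    std::vector<int> edges;
    if (count <= 0) return edges;
    for (int i = 0; i <= count; ++i) {
        // Widen before multiplying, divide last to spread the remainder.
        edges.push_back(static_cast<int>(static_cast<long long>(i) * width / count));
    }
    return edges;
}
```

For a width of 1000 and 3 tiles, the edges are 0, 333, 666, and 1000. A fixed tile width of `1000 / 3 = 333` would end at 999 and leave a one-pixel gap.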

## Share Render

The share render is a **separate SDK child window** for displaying screen shares:

```cpp
pMgr->CreateShareRender(&pShareRender, hParentWnd, rc);
pShareRender->SetEvent(&shareListener);
pShareRender->Hide(); // Hidden until someone shares

// When sharing starts (via onSharingSourceNotification):
pShareRender->SetShareSourceID(shareSourceID);
pShareRender->Show();
pShareRender->SetViewMode(CSM_FULLFILL); // or CSM_LETTER_BOX
```

## Relevant SDK DLLs

- `zVideoUI.dll`, `zVideoApp.dll`, `zVideoAppFrame.dll`: core video rendering
- `avcodec_zm-59.dll`, `avutil_zm-57.dll`, `swscale_zm-6.dll`: FFmpeg libraries (codecs, shared utilities, scaling and pixel-format conversion)
- `clDNN64.dll`, `mkldnn.dll`: Intel deep neural network libraries for AI features (background blur, etc.)

---

**See also:**
- [Custom UI Working Code Example](../examples/custom-ui-video-rendering.md)
- [Two Approaches: SDK-Rendered vs Self-Rendered](custom-ui-vs-raw-data.md)
- [Custom UI Interface Methods](../references/interface-methods.md)
