# Two Approaches to Custom UI: SDK-Rendered vs Self-Rendered

> **Skill**: Zoom Meeting SDK (Windows)  
> **Category**: Concepts  
> **Prerequisite**: [Custom UI Architecture](custom-ui-architecture.md), [Raw Video Capture](../examples/raw-video-capture.md)

## Overview

There are two fundamentally different ways to build a custom meeting UI with the Zoom SDK. Both require Custom UI mode (`ENABLE_CUSTOMIZED_UI_FLAG`), but they differ in who renders the video.

## Approach 1: SDK-Rendered (ICustomizedVideoContainer)

The SDK renders video into your window using Direct3D. You control the layout; the SDK controls the pixels.

### How it works
```
Your Win32 Window
  -> SDK creates child HWND inside it
    -> SDK renders video via D3D11 into child HWND
      -> You call SetPos(RECT) to position video elements
```

### You control
- Window creation, sizing, positioning
- Which participants are visible and where (`SetPos`)
- Active speaker vs gallery layout
- Your own UI controls (buttons, toolbar)
- Background color (`SetBkColor`)
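
Because layout in this approach comes down to choosing a rectangle per element, a gallery view can be sketched as plain arithmetic. In this minimal sketch, `Rect` is a hypothetical stand-in for the Win32 `RECT`, and `galleryLayout` is an illustrative helper, not an SDK function.

```cpp
#include <cassert>
#include <vector>

// Hypothetical stand-in with the same four fields as the Win32 RECT.
struct Rect { long left, top, right, bottom; };

// Hypothetical helper: splits a width x height area into a near-square
// grid and returns one rectangle per participant, filled row by row.
std::vector<Rect> galleryLayout(long width, long height, int count) {
    assert(width >= 0 && height >= 0);
    std::vector<Rect> tiles;
    if (count <= 0) return tiles;

    int cols = 1;
    while (cols * cols < count) ++cols;          // ceil(sqrt(count))
    const int rows = (count + cols - 1) / cols;  // ceil(count / cols)

    for (int i = 0; i < count; ++i) {
        const int c = i % cols;
        const int r = i / cols;
        // Edges come from the full size, so neighbours share a boundary.
        tiles.push_back({width * c / cols, height * r / rows,
                         width * (c + 1) / cols, height * (r + 1) / rows});
    }
    return tiles;
}
```

For five participants in a 1280x720 area this yields a 3x2 grid. Each result would be copied into a `RECT` and passed to `SetPos`, then recomputed when the window is resized or the participant count changes.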

### SDK controls
- Actual video decoding and rendering
- D3D pipeline
- Frame timing
- Video quality / resolution scaling

### Key APIs
- `CreateCustomizedUIMgr()` / `DestroyCustomizedUIMgr()`
- `ICustomizedUIMgr::CreateVideoContainer()` / `DestroyVideoContainer()`
- `ICustomizedVideoContainer::CreateVideoElement()`
- `IActiveVideoRenderElement::Start()` / `Stop()`
- `INormalVideoRenderElement::Subscribe(userId)`
- `IVideoRenderElement::SetPos(RECT)` / `Show()` / `Hide()`
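
One way these element calls might fit together is sketched here: bind a page of users to a pool of existing elements and hide the unused ones. `FakeElement`, `Rect`, and `showPage` are hypothetical; `FakeElement` only borrows the method names listed above, and its signatures are simplified assumptions rather than the SDK's declarations.

```cpp
#include <cassert>
#include <cstddef>
#include <vector>

struct Rect { long left, top, right, bottom; };  // stand-in for RECT

// Hypothetical test double for a normal video render element.
// Assumption: simplified signatures with no error reporting.
struct FakeElement {
    unsigned int userId = 0;
    Rect pos = {0, 0, 0, 0};
    bool visible = false;
    void Subscribe(unsigned int id) { userId = id; }
    void SetPos(Rect r) { pos = r; }
    void Show() { visible = true; }
    void Hide() { visible = false; }
};

// Hypothetical helper: element i shows users[i] at tiles[i];
// elements beyond the user list are hidden.
template <class Element>
void showPage(const std::vector<Element*>& pool,
              const std::vector<unsigned int>& users,
              const std::vector<Rect>& tiles) {
    assert(users.size() <= pool.size() && users.size() <= tiles.size());
    for (std::size_t i = 0; i < pool.size(); ++i) {
        if (i < users.size()) {
            pool[i]->Subscribe(users[i]);
            pool[i]->SetPos(tiles[i]);
            pool[i]->Show();
        } else {
            pool[i]->Hide();
        }
    }
}
```

Reusing a fixed pool avoids creating and destroying elements on every page change. Real code should also check the result of each SDK call.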

### Best for
- Standard meeting applications
- Apps that need a meeting window with video
- Rapid development (less code)
- When you don't need pixel-level access

### Limitations
- No access to raw video frames
- Cannot apply custom filters/effects
- Cannot render video in your own graphics engine
- Cannot pop an individual element out into its own window (elements are regions within one container)
- Single rendering surface per container

---

## Approach 2: Self-Rendered (IZoomSDKRenderer + Raw Data)

You receive raw YUV420 frames for each subscribed participant and render them yourself, which gives you full control over every pixel.

### How it works
```
SDK decodes video internally
  -> IZoomSDKRendererDelegate::onRawDataFrameReceived(YUVRawDataI420*)
    -> You get raw pixel data (Y, U, V planes)
      -> You render with your own engine (D3D11, OpenGL, GDI, etc.)
```
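
The hand-off between the callback and your renderer can be sketched as a single-slot mailbox. The planes are tightly packed. `I420Frame` and `LatestFrameSlot` are hypothetical names.

```cpp
#include <cassert>
#include <cstddef>
#include <cstdint>
#include <mutex>
#include <utility>
#include <vector>

// Hypothetical owned copy of one I420 frame.
struct I420Frame {
    unsigned width = 0, height = 0;
    std::vector<std::uint8_t> y, u, v;
};

// Hypothetical mailbox that keeps only the newest frame.
class LatestFrameSlot {
public:
    // Intended for the frame callback. Planes are tightly packed.
    void publish(const std::uint8_t* y, const std::uint8_t* u,
                 const std::uint8_t* v, unsigned w, unsigned h) {
        assert(y && u && v);
        const std::size_t luma = static_cast<std::size_t>(w) * h;
        // U and V are subsampled 2x in each direction.
        const std::size_t chroma =
            static_cast<std::size_t>(w / 2) * (h / 2);
        I420Frame f;  // copy outside the lock to keep it short
        f.width = w;
        f.height = h;
        f.y.assign(y, y + luma);
        f.u.assign(u, u + chroma);
        f.v.assign(v, v + chroma);
        std::lock_guard<std::mutex> lock(mu_);
        frame_ = std::move(f);  // replaces any frame not yet taken
        fresh_ = true;
    }

    // Intended for the render loop. Returns false if nothing new arrived.
    bool take(I420Frame& out) {
        std::lock_guard<std::mutex> lock(mu_);
        if (!fresh_) return false;
        out = std::move(frame_);
        fresh_ = false;
        return true;
    }

private:
    std::mutex mu_;
    I420Frame frame_;
    bool fresh_ = false;
};
```

Dropping stale frames keeps display latency low when rendering falls behind. A recorder that needs every frame would use a bounded queue instead.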

### You control
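- The same window, layout, and UI decisions as in Approach 1, implemented in your own rendering code rather than through `SetPos` / `SetBkColor`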
- Raw pixel access (YUV420 frames)
- Your own rendering pipeline (D3D11, OpenGL, Vulkan, GDI, etc.)
- Custom video processing (filters, watermarks, overlays, effects)
- Multiple separate windows per participant
- Picture-in-picture
- Recording/streaming with effects applied
- Arbitrary layouts, not limited to rectangular regions
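
As a small example of the processing that pixel access allows, the sketch below brightens a rectangle on the luma (Y) plane, which could serve as a watermark backdrop. It assumes a tightly packed copy of the plane and limited-range video (white at 235); `stampLumaBox` is a hypothetical helper.

```cpp
#include <algorithm>
#include <cassert>
#include <cstddef>
#include <cstdint>
#include <vector>

// Hypothetical helper: alpha-blends a box toward white on the Y plane.
// alpha ranges from 0 (no change) to 255 (fully white).
// Assumption: limited-range luma, so white is 235.
void stampLumaBox(std::vector<std::uint8_t>& y, int width, int height,
                  int x0, int y0, int boxW, int boxH, int alpha) {
    assert(alpha >= 0 && alpha <= 255);
    assert(y.size() >= static_cast<std::size_t>(width) * height);
    const int kWhite = 235;
    // Clip the box to the frame so out-of-range input is harmless.
    const int xEnd = std::min(width, x0 + boxW);
    const int yEnd = std::min(height, y0 + boxH);
    for (int row = std::max(0, y0); row < yEnd; ++row) {
        for (int col = std::max(0, x0); col < xEnd; ++col) {
            std::uint8_t& p = y[static_cast<std::size_t>(row) * width + col];
            // Integer blend, rounded to the nearest value.
            p = static_cast<std::uint8_t>(
                (p * (255 - alpha) + kWhite * alpha + 127) / 255);
        }
    }
}
```

Only brightness changes because U and V are untouched; a colored overlay would need to blend the chroma planes as well.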

### SDK provides
- Decoded video frames as `YUVRawDataI420*`
- Frame metadata (width, height, rotation)
- Per-participant subscription
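
The frame metadata is what lets you draw without distortion. A minimal sketch, assuming rotation is expressed in degrees as a multiple of 90, fits a frame into a view while preserving its aspect ratio. `Rect` and `fitFrame` are hypothetical names.

```cpp
#include <cassert>
#include <utility>

struct Rect { long left, top, right, bottom; };  // stand-in for RECT

// Hypothetical helper: centers the rotated frame inside the view,
// scaled as large as possible without cropping.
// Assumption: rotationDeg is a multiple of 90.
Rect fitFrame(long frameW, long frameH, int rotationDeg,
              long viewW, long viewH) {
    assert(frameW > 0 && frameH > 0 && rotationDeg % 90 == 0);
    // A quarter turn swaps the displayed width and height.
    if (rotationDeg % 180 != 0) std::swap(frameW, frameH);

    long w = viewW;                    // try filling the width first
    long h = viewW * frameH / frameW;
    if (h > viewH) {                   // too tall: fill the height instead
        h = viewH;
        w = viewH * frameW / frameH;
    }
    const long left = (viewW - w) / 2;
    const long top = (viewH - h) / 2;
    return {left, top, left + w, top + h};
}
```

This only computes the destination rectangle; the pixels still have to be rotated by your rendering pipeline.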

### Key APIs
- `createRenderer()` — creates a renderer for one participant
- `IZoomSDKRenderer::setRawDataResolution()` — set quality
- `IZoomSDKRenderer::subscribe(userId)` — bind to participant
- `IZoomSDKRendererDelegate::onRawDataFrameReceived(YUVRawDataI420*)` — frame callback
- `IZoomSDKRendererDelegate::onRawDataStatusChanged(RawDataStatus)` — status changes
- Raw recording: `IMeetingRecordingController::StartRawRecording()`
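
Since each renderer serves one participant, your code has to keep the set of renderers in step with the users you want to see. One possible approach is a set difference, sketched below; `RendererPlan` and `planRenderers` are hypothetical and make no SDK calls.

```cpp
#include <algorithm>
#include <cassert>
#include <iterator>
#include <set>
#include <vector>

// Hypothetical result: user IDs needing a new renderer or a teardown.
struct RendererPlan {
    std::vector<unsigned int> create;
    std::vector<unsigned int> release;
};

// Hypothetical helper: compares current renderers with the desired set.
RendererPlan planRenderers(const std::set<unsigned int>& active,
                           const std::set<unsigned int>& wanted) {
    RendererPlan plan;
    // Wanted but not yet active.
    std::set_difference(wanted.begin(), wanted.end(), active.begin(),
                        active.end(), std::back_inserter(plan.create));
    // Active but no longer wanted.
    std::set_difference(active.begin(), active.end(), wanted.begin(),
                        wanted.end(), std::back_inserter(plan.release));
    // Applying the plan must leave exactly the wanted number of renderers.
    assert(active.size() + plan.create.size() - plan.release.size() ==
           wanted.size());
    return plan;
}
```

Each ID in `create` would go through `createRenderer()`, `setRawDataResolution()`, and `subscribe()`, while users present in both sets keep their existing renderer.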

### Best for
- Custom rendering engines
- Video processing / effects
- Multi-window layouts
- Recording with overlays
- Streaming applications
- Research / computer vision

### Limitations
- More code to write (you handle all rendering)
- Must convert YUV420 to RGB/BGRA for display
- Must manage frame buffers and timing
- Higher CPU usage if not GPU-accelerated
- Must call `StartRawRecording()` before frames flow
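
The YUV420-to-BGRA step can be sketched on the CPU with the common integer approximation of BT.601. Limited-range BT.601 and tightly packed planes are assumptions here, not something the SDK is confirmed to guarantee; `i420ToBgra` and `scaleToByte` are hypothetical helpers.

```cpp
#include <cassert>
#include <cstddef>
#include <cstdint>
#include <vector>

// Hypothetical helper: drops 8 fractional bits and clamps to 0..255.
std::uint8_t scaleToByte(int fixedPoint) {
    if (fixedPoint < 0) return 0;
    const int v = fixedPoint >> 8;
    return static_cast<std::uint8_t>(v > 255 ? 255 : v);
}

// Hypothetical helper. Assumptions: BT.601 limited range, packed planes.
std::vector<std::uint8_t> i420ToBgra(const std::uint8_t* y,
                                     const std::uint8_t* u,
                                     const std::uint8_t* v,
                                     int width, int height) {
    assert(y && u && v && width > 0 && height > 0);
    const int chromaW = (width + 1) / 2;
    std::vector<std::uint8_t> out(static_cast<std::size_t>(width) * height * 4);
    std::size_t o = 0;
    for (int row = 0; row < height; ++row) {
        for (int col = 0; col < width; ++col) {
            // One U/V sample covers a 2x2 block of luma samples.
            const int ci = (row / 2) * chromaW + col / 2;
            const int c = y[row * width + col] - 16;
            const int d = u[ci] - 128;
            const int e = v[ci] - 128;
            out[o++] = scaleToByte(298 * c + 516 * d + 128);            // B
            out[o++] = scaleToByte(298 * c - 100 * d - 208 * e + 128);  // G
            out[o++] = scaleToByte(298 * c + 409 * e + 128);            // R
            out[o++] = 255;                                             // A
        }
    }
    return out;
}
```

This per-pixel loop is where much of the extra CPU cost comes from. Uploading the three planes as textures and converting in a pixel shader moves that work to the GPU.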

---

## Approach 3: Hybrid (Both Together)

You can combine both approaches in the same application:

```
Custom UI mode enabled
  |
  +-- ICustomizedVideoContainer for main meeting view
  |     (SDK renders, you handle layout)
  |
  +-- IZoomSDKRenderer for specific participants
        (raw frames for recording, processing, pop-out windows)
```

### Use cases
- Main meeting window uses SDK rendering (efficient, easy)
- Simultaneously capture raw frames for recording with watermarks
- Pop out a specific participant into a custom-rendered window
- Apply computer vision to one participant's feed while showing others normally

### How to combine
1. Initialize with `ENABLE_CUSTOMIZED_UI_FLAG`
2. Create `ICustomizedVideoContainer` for the main view
3. Call `StartRawRecording()` so raw frames can flow
4. Call `createRenderer()` + `subscribe()` for the specific users you need raw data from; both rendering paths then run simultaneously
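
The steps above can be sketched as an ordered startup routine, including the `StartRawRecording()` call that raw frames depend on. `HybridOps`, `HybridState`, and `startHybrid` are hypothetical; each callback stands in for your own wrapper around the real SDK calls, and falling back to the SDK view alone is a design assumption.

```cpp
#include <cassert>
#include <functional>
#include <vector>

// Hypothetical wrappers; each returns true on success.
struct HybridOps {
    std::function<bool()> initCustomUi;         // ENABLE_CUSTOMIZED_UI_FLAG
    std::function<bool()> createMainContainer;  // ICustomizedVideoContainer
    std::function<bool()> startRawRecording;    // StartRawRecording()
    std::function<bool(unsigned int)> subscribeRaw;  // createRenderer + subscribe
};

enum class HybridState { Failed, SdkViewOnly, Hybrid };

// Hypothetical helper: the main view is required, raw feeds are optional.
HybridState startHybrid(const HybridOps& ops,
                        const std::vector<unsigned int>& rawUsers) {
    assert(ops.initCustomUi && ops.createMainContainer &&
           ops.startRawRecording && ops.subscribeRaw);
    if (!ops.initCustomUi() || !ops.createMainContainer())
        return HybridState::Failed;
    if (rawUsers.empty() || !ops.startRawRecording())
        return HybridState::SdkViewOnly;

    bool anyRaw = false;
    for (unsigned int id : rawUsers) {
        if (ops.subscribeRaw(id)) anyRaw = true;  // keep going on failure
    }
    return anyRaw ? HybridState::Hybrid : HybridState::SdkViewOnly;
}
```

Treating the raw path as optional means the meeting window keeps working even if raw recording cannot start.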

---

## Comparison Table

| Feature | SDK-Rendered | Self-Rendered | Hybrid |
|---------|-------------|---------------|--------|
| Raw pixel access | No | Yes | Yes (selected users) |
| Custom filters/effects | No | Yes | Yes (selected users) |
| Multiple windows | No (regions in 1 container) | Yes | Yes |
| Rendering effort | Minimal | High | Medium |
| CPU usage | Low (SDK uses D3D) | Higher (unless GPU) | Medium |
| Code complexity | Low | High | Medium |
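| Layout flexibility | RECT regions | Unlimited | RECT regions in main view, unlimited for raw feeds |
| Active speaker tracking | Built-in (`VideoRenderElement_ACTIVE`) | Manual | Built-in for main view, manual for raw feeds |
| Screen share display | Built-in (`ICustomizedShareRender`) | Manual from raw data | Built-in or manual from raw data |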
| Time to implement | Hours | Days | Hours + targeted raw data |

---

## Decision Guide

**Use SDK-Rendered when:**
- You just need a meeting window with custom layout
- You want to add your own toolbar/controls around the video
- Development speed matters
- You don't need to touch the video pixels

**Use Self-Rendered when:**
- You need to apply effects/filters to video
- You're building a custom rendering engine
- You need participants in separate windows
- You're doing computer vision / ML on the video
- You need full pixel control

**Use Hybrid when:**
- You want the simplicity of SDK rendering for the main view
- You also need raw frames for specific purposes (recording, one pop-out window, etc.)

---

**See also:**
- [Custom UI Architecture](custom-ui-architecture.md) — How SDK rendering works internally
- [Custom UI Video Rendering Example](../examples/custom-ui-video-rendering.md) — SDK-rendered approach
- [Raw Video Capture](../examples/raw-video-capture.md) — Self-rendered approach
