# SDK Architecture Pattern: The Universal Implementation Formula

## Core Concept

The Zoom Windows Meeting SDK applies one **consistent architectural pattern** across its features: a controller exposes the actions, and a listener interface delivers the callbacks. Once you understand this pattern, you can implement a new feature by reading its `.h` header file.

---

## The Universal Pattern

Every SDK feature follows this 3-step pattern:

### 1. Get the Controller/Helper (Singleton Pattern)

```cpp
// Pattern: meetingService->Get[Feature]Controller()
IMeetingAudioController* audioCtrl = meetingService->GetMeetingAudioController();
IMeetingChatController* chatCtrl = meetingService->GetMeetingChatController();
IMeetingVideoController* videoCtrl = meetingService->GetMeetingVideoController();
```

### 2. Implement the Event Listener Interface (Observer Pattern)

```cpp
// Pattern: I[Feature]Event or I[Feature]CtrlEvent
class MyAudioListener : public IMeetingAudioCtrlEvent {
public:
    void onUserAudioStatusChange(IList<IUserAudioStatus*>* lstAudioStatusChange) override {
        // React to audio events
    }
    // ... implement all pure virtual methods
};
```

### 3. Register Listener and Use Controller Methods

```cpp
// Pattern: controller->SetEvent(listener), then call methods
audioCtrl->SetEvent(new MyAudioListener());
audioCtrl->MuteAudio(userId, true);  // Use feature
```
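
The three steps can be sketched end to end without the SDK installed. This is a minimal model, assuming simplified stand-in types: every `Mock*` name, `onMuted`, and `MuteRecorder` is hypothetical, and the callback fires synchronously here, whereas real SDK callbacks arrive through the Windows message loop.

```cpp
#include <vector>

// Hypothetical stand-ins for the SDK interfaces (not real SDK types)
class IMockAudioEvent {
public:
    virtual ~IMockAudioEvent() = default;
    virtual void onMuted(unsigned int userId) = 0;
};

class MockAudioController {
public:
    void SetEvent(IMockAudioEvent* listener) { listener_ = listener; }
    void MuteAudio(unsigned int userId) {
        if (listener_) listener_->onMuted(userId);  // Notify the observer
    }
private:
    IMockAudioEvent* listener_ = nullptr;
};

class MockMeetingService {
public:
    MockAudioController* GetAudioController() { return &audio_; }
private:
    MockAudioController audio_;  // One controller per service
};

// Step 2: implement the listener interface
class MuteRecorder : public IMockAudioEvent {
public:
    void onMuted(unsigned int userId) override { mutedUsers.push_back(userId); }
    std::vector<unsigned int> mutedUsers;
};

std::vector<unsigned int> RunPatternDemo() {
    MuteRecorder recorder;
    MockMeetingService service;
    MockAudioController* ctrl = service.GetAudioController();  // Step 1
    ctrl->SetEvent(&recorder);                                 // Step 3: register
    ctrl->MuteAudio(42);                                       // Step 3: use
    return recorder.mutedUsers;
}
```

Application code never calls `onMuted` directly; it only calls the controller, and the controller calls back.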

---

## Complete Architecture Overview

### The Singleton Services

**Top-level services** (created via global functions):

```cpp
// Authentication Service (JWT, user login)
IAuthService* authService;
CreateAuthService(&authService);

// Meeting Service (join, leave, access features)
IMeetingService* meetingService;
CreateMeetingService(&meetingService);
```
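
Both factories return the service through an out-parameter, so it is easy to forget the cleanup call. One option is to wrap the pointer in a `std::unique_ptr` with a custom deleter. The sketch below assumes a create/destroy function pair; the `Mock*` names, the `sdkReady` flag, and the live counter are hypothetical.

```cpp
#include <memory>

// Hypothetical stand-ins for the SDK's error enum and create/destroy pair
enum MockError { MOCK_SUCCESS, MOCK_UNINITIALIZED };
struct MockService {};
int g_liveServices = 0;  // Counts services that have not been destroyed

MockError MockCreateService(MockService** out, bool sdkReady) {
    if (!sdkReady) return MOCK_UNINITIALIZED;
    *out = new MockService();
    ++g_liveServices;
    return MOCK_SUCCESS;
}

void MockDestroyService(MockService* service) {
    delete service;
    --g_liveServices;
}

// The deleter calls the destroy function instead of a plain delete
struct ServiceDeleter {
    void operator()(MockService* service) const { MockDestroyService(service); }
};
using ServicePtr = std::unique_ptr<MockService, ServiceDeleter>;

// Returns an empty pointer when creation fails
ServicePtr MakeService(bool sdkReady) {
    MockService* raw = nullptr;
    if (MockCreateService(&raw, sdkReady) != MOCK_SUCCESS) return nullptr;
    return ServicePtr(raw);
}
```

The service is released on every exit path, including early returns.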

### Feature Controllers (35+ Available)

**All controllers** are accessed through `IMeetingService->Get[Feature]Controller()`:

```cpp
// Audio features
IMeetingAudioController* audioCtrl = meetingService->GetMeetingAudioController();

// Video features
IMeetingVideoController* videoCtrl = meetingService->GetMeetingVideoController();

// Chat features
IMeetingChatController* chatCtrl = meetingService->GetMeetingChatController();

// Participants management
IMeetingParticipantsController* participantsCtrl = meetingService->GetMeetingParticipantsController();

// Recording features
IMeetingRecordingController* recordingCtrl = meetingService->GetMeetingRecordingController();

// Screen sharing
IMeetingShareController* shareCtrl = meetingService->GetMeetingShareController();

// Waiting room
IMeetingWaitingRoomController* waitingRoomCtrl = meetingService->GetMeetingWaitingRoomController();

// Webinar features
IMeetingWebinarController* webinarCtrl = meetingService->GetMeetingWebinarController();

// Breakout rooms
IMeetingBOController* boCtrl = meetingService->GetMeetingBOController();

// AI Companion
IMeetingAICompanionController* aiCtrl = meetingService->GetMeetingAICompanionController();

// Q&A
IMeetingQAController* qaCtrl = meetingService->GetMeetingQAController();

// Polling
IMeetingPollingController* pollingCtrl = meetingService->GetMeetingPollingController();

// Whiteboard
IMeetingWhiteboardController* whiteboardCtrl = meetingService->GetMeetingWhiteboardController();

// Closed captions
IClosedCaptionController* captionCtrl = meetingService->GetMeetingClosedCaptionController();

// Live streaming
IMeetingLiveStreamController* liveStreamCtrl = meetingService->GetMeetingLiveStreamController();

// Emoji reactions
IEmojiReactionController* emojiCtrl = meetingService->GetMeetingEmojiReactionController();

// Interpretation
IMeetingInterpretationController* interpretCtrl = meetingService->GetMeetingInterpretationController();

// Remote support
IMeetingRemoteSupportController* remoteSupportCtrl = meetingService->GetMeetingRemoteSupportController();

// Encryption
IMeetingEncryptionController* encryptionCtrl = meetingService->GetInMeetingEncryptionController();

// ... and 15+ more controllers!
```

**Complete list** (35 controllers as of SDK v6.7.2):
1. `GetMeetingAudioController()` - Audio mute/unmute
2. `GetMeetingVideoController()` - Video start/stop
3. `GetMeetingShareController()` - Screen sharing
4. `GetMeetingChatController()` - Meeting chat
5. `GetMeetingParticipantsController()` - Participant management
6. `GetMeetingRecordingController()` - Recording/raw data
7. `GetMeetingWaitingRoomController()` - Waiting room management
8. `GetMeetingWebinarController()` - Webinar features
9. `GetMeetingBOController()` - Breakout rooms
10. `GetMeetingAICompanionController()` - AI features
11. `GetMeetingQAController()` - Q&A management
12. `GetMeetingPollingController()` - Polls/surveys
13. `GetMeetingWhiteboardController()` - Whiteboard
14. `GetMeetingClosedCaptionController()` - Captions
15. `GetMeetingLiveStreamController()` - Live streaming
16. `GetMeetingEmojiReactionController()` - Emoji reactions
17. `GetMeetingInterpretationController()` - Language interpretation
18. `GetMeetingSignInterpretationController()` - Sign language
19. `GetMeetingRemoteSupportController()` - Remote support
20. `GetMeetingEncryptionController()` - E2E encryption
21. `GetMeetingRawArchivingController()` - Raw archiving
22. `GetMeetingReminderController()` - Meeting reminders
23. `GetMeetingSmartSummaryController()` - Smart summary (deprecated)
24. `GetUIController()` - UI controls
25. `GetAnnotationController()` - Annotations
26. `GetMeetingRemoteController()` - Remote control
27. `GetH323Helper()` - H.323 support
28. `GetMeetingPhoneHelper()` - Phone dial-in
29. `GetMeetingRealNameAuthController()` - Real name auth
30. `GetMeetingAANController()` - Auto Accept Notification
31. `GetMeetingImmersiveController()` - Immersive view
32. `GetMeetingDocsController()` - Documents
33. `GetMeetingIndicatorController()` - Meeting indicators
34. `GetMeetingProductionStudioController()` - Production studio
35. And more in future versions...

---

## Deep Dive: Audio Feature Example

Let's implement audio mute/unmute to demonstrate the pattern:

### Step 1: Read the Header File

Open `SDK/x64/h/meeting_service_components/meeting_audio_interface.h` and locate the listener and controller interfaces (abridged here):

```cpp
// The event listener interface
class IMeetingAudioCtrlEvent {
public:
    virtual void onUserAudioStatusChange(IList<IUserAudioStatus*>* lstAudioStatusChange) = 0;
    virtual void onUserActiveAudioChange(IList<unsigned int>* plstActiveAudioUser) = 0;
    // ... more callback methods
};

// The controller interface
class IMeetingAudioController {
public:
    virtual SDKError SetEvent(IMeetingAudioCtrlEvent* pEvent) = 0;
    virtual SDKError JoinVoip() = 0;
    virtual SDKError MuteAudio(unsigned int userid, bool allowUnmuteBySelf = true) = 0;
    virtual SDKError UnMuteAudio(unsigned int userid) = 0;
    // ... more control methods
};
```

### Step 2: Implement the Event Listener

**AudioEventListener.h**:
```cpp
#pragma once
#include <windows.h>
#include <cstdint>
#include <meeting_service_components/meeting_audio_interface.h>
#include <iostream>

using namespace ZOOM_SDK_NAMESPACE;

class AudioEventListener : public IMeetingAudioCtrlEvent {
public:
    // Implement ALL pure virtual methods from IMeetingAudioCtrlEvent
    void onUserAudioStatusChange(IList<IUserAudioStatus*>* lstAudioStatusChange) override;
    void onUserActiveAudioChange(IList<unsigned int>* plstActiveAudioUser) override;
    void onHostRequestStartAudio(IRequestStartAudioHandler* handler) override;
    void onMuteOnEntryStatusChange(bool bEnabled) override;
    // ... implement all other required methods
};
```

**AudioEventListener.cpp**:
```cpp
#include "AudioEventListener.h"

void AudioEventListener::onUserAudioStatusChange(IList<IUserAudioStatus*>* lstAudioStatusChange) {
    if (!lstAudioStatusChange) return;
    
    int count = lstAudioStatusChange->GetCount();
    for (int i = 0; i < count; i++) {
        IUserAudioStatus* audioStatus = lstAudioStatusChange->GetItem(i);
        if (!audioStatus) continue;  // Skip empty entries
        unsigned int userId = audioStatus->GetUserId();
        AudioStatus status = audioStatus->GetStatus();
        
        std::cout << "[AUDIO] User " << userId << " status changed: " << status << std::endl;
    }
}

void AudioEventListener::onUserActiveAudioChange(IList<unsigned int>* plstActiveAudioUser) {
    if (!plstActiveAudioUser) return;
    
    int count = plstActiveAudioUser->GetCount();
    std::cout << "[AUDIO] Active speakers: " << count << std::endl;
}

void AudioEventListener::onHostRequestStartAudio(IRequestStartAudioHandler* handler) {
    std::cout << "[AUDIO] Host requests unmute" << std::endl;
    // Auto-accept or ignore based on your logic
    if (handler) {
        handler->Accept();  // or handler->Ignore()
    }
}

void AudioEventListener::onMuteOnEntryStatusChange(bool bEnabled) {
    std::cout << "[AUDIO] Mute on entry: " << (bEnabled ? "enabled" : "disabled") << std::endl;
}
```

### Step 3: Use the Feature

**main.cpp**:
```cpp
void SetupAudioFeatures() {
    // 1. Get the controller (singleton)
    IMeetingAudioController* audioCtrl = meetingService->GetMeetingAudioController();
    if (!audioCtrl) {
        std::cerr << "Failed to get audio controller" << std::endl;
        return;
    }
    
    // 2. Set event listener
    audioCtrl->SetEvent(new AudioEventListener());
    
    // 3. Use controller methods
    
    // Join audio (connect to VoIP)
    SDKError err = audioCtrl->JoinVoip();
    if (err == SDKERR_SUCCESS) {
        std::cout << "[AUDIO] Joined VoIP successfully" << std::endl;
    }
    
    // Mute yourself (userId = 0 or your own user ID)
    audioCtrl->MuteAudio(0, true);
    std::cout << "[AUDIO] Muted self" << std::endl;
    
    // Unmute yourself
    audioCtrl->UnMuteAudio(0);
    std::cout << "[AUDIO] Unmuted self" << std::endl;
    
    // Mute all participants (host only, userId = 0 for all)
    audioCtrl->MuteAudio(0, false);  // false = don't allow self-unmute
    std::cout << "[AUDIO] Muted all participants" << std::endl;
}
```

---

## The Pattern Applied to ANY Feature

### Example: Implementing Chat

**Step 1: Read header** (`meeting_chat_interface.h`)

```cpp
class IMeetingChatCtrlEvent {
public:
    virtual void onChatMsgNotification(IChatMsgInfo* chatMsg) = 0;
    // ... more methods
};

class IMeetingChatController {
public:
    virtual SDKError SetEvent(IMeetingChatCtrlEvent* pEvent) = 0;
    // Confirm the send method's exact name and signature in your SDK version's header
    virtual SDKError SendChatTo(const wchar_t* receiver, const wchar_t* content) = 0;
    // ... more methods
};
```

**Step 2: Implement listener**

```cpp
class ChatEventListener : public IMeetingChatCtrlEvent {
public:
    void onChatMsgNotification(IChatMsgInfo* chatMsg) override {
        if (!chatMsg) return;
        std::wcout << L"[CHAT] From: " << chatMsg->GetSenderDisplayName()
                   << L", Message: " << chatMsg->GetContent() << std::endl;
    }
    // ... implement all other pure virtual methods
};
```

**Step 3: Use it**

```cpp
IMeetingChatController* chatCtrl = meetingService->GetMeetingChatController();
chatCtrl->SetEvent(new ChatEventListener());
chatCtrl->SendChatTo(L"everyone", L"Hello from bot!");
```

### Example: Implementing Screen Share Detection

**Step 1: Read header** (`meeting_sharing_interface.h`)

```cpp
class IMeetingShareCtrlEvent {
public:
    virtual void onSharingStatus(SharingStatus status, unsigned int userId) = 0;
    // ... more methods
};
```

**Step 2: Implement listener**

```cpp
class ShareEventListener : public IMeetingShareCtrlEvent {
    void onSharingStatus(SharingStatus status, unsigned int userId) override {
        if (status == Sharing_Self_Send_Begin) {
            std::cout << "[SHARE] User " << userId << " started sharing" << std::endl;
        } else if (status == Sharing_Self_Send_End) {
            std::cout << "[SHARE] User " << userId << " stopped sharing" << std::endl;
        }
    }
};
```

**Step 3: Use it**

```cpp
IMeetingShareController* shareCtrl = meetingService->GetMeetingShareController();
shareCtrl->SetEvent(new ShareEventListener());
```
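
Logging only shows transitions; a bot usually needs to know who is sharing right now. One way is to fold the begin/end callbacks into a set of user IDs. This is a minimal sketch, assuming each begin event is paired with an end event for the same user; `MockSharingStatus` and `ShareTracker` are hypothetical names.

```cpp
#include <cstddef>
#include <set>

// Hypothetical stand-in for the SDK's SharingStatus enum
enum class MockSharingStatus { Begin, End, Other };

// Hypothetical helper, called from the sharing-status callback
class ShareTracker {
public:
    void OnSharingStatus(MockSharingStatus status, unsigned int userId) {
        if (status == MockSharingStatus::Begin) {
            sharers_.insert(userId);  // A repeated Begin is harmless in a set
        } else if (status == MockSharingStatus::End) {
            sharers_.erase(userId);   // Erasing an unknown ID is a no-op
        }
        // Any other status leaves the set unchanged
    }

    bool IsSharing(unsigned int userId) const { return sharers_.count(userId) > 0; }
    std::size_t SharerCount() const { return sharers_.size(); }

private:
    std::set<unsigned int> sharers_;
};
```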

---

## Key Architectural Insights

### 1. Controllers are Singletons

Each controller is a singleton accessed through `meetingService`:

```cpp
// Always returns the SAME instance
IMeetingAudioController* ctrl1 = meetingService->GetMeetingAudioController();
IMeetingAudioController* ctrl2 = meetingService->GetMeetingAudioController();
// ctrl1 == ctrl2 (same pointer)
```

**Why this matters**: Any code that can reach `meetingService` can fetch the controller again, so you don't need to pass controller pointers around.

### 2. Event Listeners Use Observer Pattern

```cpp
// SDK maintains the listener internally
audioCtrl->SetEvent(new AudioEventListener());

// SDK calls listener methods when events occur
// You don't call these methods yourself!
```

**Why this matters**: The SDK manages listener lifecycle. Use `new` and let SDK handle cleanup.

### 3. Controllers Have Both Actions and Queries

**Actions** (change state):
```cpp
audioCtrl->MuteAudio(userId, true);        // DO something
chatCtrl->SendChatTo(L"user", L"hello");   // DO something
```

**Queries** (get information):
```cpp
bool isMuted = audioCtrl->IsAudioMuted(userId);    // GET information
bool isHost = participantsCtrl->IsHost(userId);     // GET information
```

### 4. Feature Availability Varies by SDK App Type

Some features require specific permissions:

```cpp
// Recording requires special SDK app type
IMeetingRecordingController* recordingCtrl = meetingService->GetMeetingRecordingController();
if (recordingCtrl) {
    SDKError canRecord = recordingCtrl->CanStartRawRecording();
    if (canRecord == SDKERR_SUCCESS) {
        recordingCtrl->StartRawRecording();
    } else {
        // Not available (wrong app type, insufficient permissions)
    }
}
```

---

## How to Implement Any Feature (Universal Recipe)

### Recipe for Success

1. **Find the header file**:
   - Look in `SDK/x64/h/meeting_service_components/`
   - File naming: `meeting_[feature]_interface.h`
   - Examples: `meeting_audio_interface.h`, `meeting_chat_interface.h`

2. **Identify the interfaces**:
   - Find `I[Feature]Event` or `I[Feature]CtrlEvent` (for callbacks)
   - Find `I[Feature]Controller` (for actions/queries)

3. **Implement the event listener**:
   - Create a class that inherits from `I[Feature]Event` or `I[Feature]CtrlEvent`
   - Implement ALL pure virtual methods (use [Interface Methods Guide](../references/interface-methods.md))
   - Add logging to see when events fire

4. **Get the controller**:
   - Call `meetingService->Get[Feature]Controller()`
   - Check for `nullptr` (might not be available)

5. **Register listener and use**:
   - Call `controller->SetEvent(new YourListener())`
   - Call controller methods to use features

6. **Test incrementally**:
   - Start with event logging only
   - Verify events fire correctly
   - Add action methods one at a time
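
The logging-only stage of the recipe can be sketched as a listener that records every callback it receives, so you can check which events fired and in what order before adding any actions. The interface and callback names here are hypothetical placeholders for whatever the feature header declares.

```cpp
#include <string>
#include <vector>

// Hypothetical feature interface with two pure virtual callbacks
class IMockFeatureEvent {
public:
    virtual ~IMockFeatureEvent() = default;
    virtual void onStarted(unsigned int userId) = 0;
    virtual void onStopped(unsigned int userId) = 0;
};

// Overrides every callback and only records it
class LoggingListener : public IMockFeatureEvent {
public:
    void onStarted(unsigned int userId) override { Record("onStarted", userId); }
    void onStopped(unsigned int userId) override { Record("onStopped", userId); }
    const std::vector<std::string>& Log() const { return log_; }

private:
    void Record(const std::string& name, unsigned int userId) {
        log_.push_back(name + ":" + std::to_string(userId));
    }
    std::vector<std::string> log_;
};
```

Marking each callback `override` makes the compiler reject any signature that does not match the header.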

---

## Complete Working Example: Mute Bot

This bot auto-mutes when joining and responds to host unmute requests:

```cpp
#include <windows.h>
#include <cstdint>
#include <meeting_service_components/meeting_audio_interface.h>
#include <iostream>

using namespace ZOOM_SDK_NAMESPACE;

class MuteBotAudioListener : public IMeetingAudioCtrlEvent {
private:
    IMeetingAudioController* audioCtrl;
    
public:
    MuteBotAudioListener(IMeetingAudioController* ctrl) : audioCtrl(ctrl) {}
    
    void onUserAudioStatusChange(IList<IUserAudioStatus*>* lstAudioStatusChange) override {
        // Just log for debugging
        std::cout << "[AUDIO] Audio status changed" << std::endl;
    }
    
    void onUserActiveAudioChange(IList<unsigned int>* plstActiveAudioUser) override {
        // Not needed for this bot
    }
    
    void onHostRequestStartAudio(IRequestStartAudioHandler* handler) override {
        std::cout << "[AUDIO] Host requested unmute - auto accepting" << std::endl;
        if (handler) {
            handler->Accept();  // Automatically accept host request
        }
    }
    
    void onMuteOnEntryStatusChange(bool bEnabled) override {
        std::cout << "[AUDIO] Mute on entry: " << bEnabled << std::endl;
    }
};

void SetupMuteBot() {
    // Get audio controller
    IMeetingAudioController* audioCtrl = meetingService->GetMeetingAudioController();
    if (!audioCtrl) return;
    
    // Register event listener
    audioCtrl->SetEvent(new MuteBotAudioListener(audioCtrl));
    
    // Join VoIP
    audioCtrl->JoinVoip();
    
    // Mute self immediately
    audioCtrl->MuteAudio(0, true);
    
    std::cout << "[BOT] Mute bot active - will auto-accept host unmute requests" << std::endl;
}
```

---

## Advanced Pattern: Multiple Feature Integration

Real bots typically use multiple controllers:

```cpp
void SetupAdvancedBot() {
    // Audio: Auto-mute on join
    IMeetingAudioController* audioCtrl = meetingService->GetMeetingAudioController();
    audioCtrl->SetEvent(new AudioEventListener());
    audioCtrl->JoinVoip();
    audioCtrl->MuteAudio(0, true);
    
    // Video: Keep video off
    IMeetingVideoController* videoCtrl = meetingService->GetMeetingVideoController();
    videoCtrl->SetEvent(new VideoEventListener());
    // Video off by default when joining with isVideoOff = true
    
    // Chat: Respond to commands
    IMeetingChatController* chatCtrl = meetingService->GetMeetingChatController();
    chatCtrl->SetEvent(new ChatCommandListener());
    chatCtrl->SendChatTo(L"everyone", L"Bot is ready!");
    
    // Participants: Track who joins/leaves
    IMeetingParticipantsController* participantsCtrl = meetingService->GetMeetingParticipantsController();
    participantsCtrl->SetEvent(new ParticipantsEventListener());
    
    // Recording: Capture meeting
    IMeetingRecordingController* recordingCtrl = meetingService->GetMeetingRecordingController();
    if (recordingCtrl->CanStartRawRecording() == SDKERR_SUCCESS) {
        recordingCtrl->StartRawRecording();
    }
}
```
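
`ChatCommandListener` is application code, and its command handling can be kept separate from the SDK callback. One possible shape is a lookup table from command text to handler. The `CommandRouter` class and the `!` prefix are assumptions for illustration.

```cpp
#include <functional>
#include <map>
#include <string>
#include <utility>

// Hypothetical helper: maps "!command" chat text to a reply
class CommandRouter {
public:
    using Handler = std::function<std::wstring()>;

    void Register(const std::wstring& command, Handler handler) {
        handlers_[command] = std::move(handler);
    }

    // Returns the reply, or an empty string when the message is not a command
    std::wstring Handle(const wchar_t* content) const {
        if (!content || content[0] != L'!') return L"";  // Assumed prefix
        auto it = handlers_.find(content + 1);           // Skip the '!'
        if (it == handlers_.end()) return L"Unknown command";
        return it->second();
    }

private:
    std::map<std::wstring, Handler> handlers_;
};
```

The chat callback would pass `chatMsg->GetContent()` to `Handle()` and send any non-empty reply through the chat controller.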

---

## Common Patterns Across All Controllers

### Pattern 1: Check Availability Before Use

```cpp
IMeetingRecordingController* ctrl = meetingService->GetMeetingRecordingController();
if (ctrl) {  // Controller exists
    SDKError canUse = ctrl->CanStartRawRecording();
    if (canUse == SDKERR_SUCCESS) {  // Feature available
        ctrl->StartRawRecording();
    }
}
```
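
The same null check, capability check, and action sequence recurs for many features, so it can be factored into one helper that also reports why a call was skipped. This sketch assumes both methods take no arguments and return an error code; `RunIfAvailable` and the `Mock*` types are hypothetical.

```cpp
// Hypothetical error codes and controller (not SDK types)
enum MockError { MOCK_SUCCESS, MOCK_NO_CONTROLLER, MOCK_NO_PERMISSION };

struct MockRecordingController {
    bool allowed = false;
    bool started = false;
    MockError CanStart() { return allowed ? MOCK_SUCCESS : MOCK_NO_PERMISSION; }
    MockError Start() { started = true; return MOCK_SUCCESS; }
};

// Runs `action` only if the controller exists and `check` succeeds
template <typename Controller>
MockError RunIfAvailable(Controller* ctrl,
                         MockError (Controller::*check)(),
                         MockError (Controller::*action)()) {
    if (!ctrl) return MOCK_NO_CONTROLLER;
    MockError err = (ctrl->*check)();
    if (err != MOCK_SUCCESS) return err;  // Pass the reason back to the caller
    return (ctrl->*action)();
}
```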

### Pattern 2: User ID = 0 Often Means "Self"

```cpp
audioCtrl->MuteAudio(0, true);      // Mute self
audioCtrl->MuteAudio(userId, true); // Mute specific user
```
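
Resolving the local user's ID explicitly avoids depending on what `0` means for a given method. A minimal sketch, assuming the participants controller can return the local user (or `nullptr` before joining); the `Mock*` types and `MuteSelf` are hypothetical.

```cpp
#include <vector>

// Hypothetical stand-ins for the user, participants, and audio interfaces
struct MockUser {
    unsigned int id;
    unsigned int GetUserID() const { return id; }
};

struct MockParticipantsController {
    MockUser* self = nullptr;  // Stays null until the meeting is joined
    MockUser* GetMySelfUser() const { return self; }
};

struct MockAudioController {
    std::vector<unsigned int> muteCalls;  // Records every ID passed to MuteAudio
    void MuteAudio(unsigned int userId) { muteCalls.push_back(userId); }
};

// Mutes only the local user; returns false if the ID cannot be resolved
bool MuteSelf(MockParticipantsController* participants, MockAudioController* audio) {
    if (!participants || !audio) return false;
    MockUser* self = participants->GetMySelfUser();
    if (!self) return false;  // Never fall back to 0
    audio->MuteAudio(self->GetUserID());
    return true;
}
```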

### Pattern 3: Event Listeners Are Optional

```cpp
// Some features work without event listener
IMeetingChatController* chatCtrl = meetingService->GetMeetingChatController();
// Don't need SetEvent() if you only send messages, don't receive
chatCtrl->SendChatTo(L"everyone", L"Hello");
```

### Pattern 4: `IList<T>` Collections

```cpp
IList<unsigned int>* participantList = participantsCtrl->GetParticipantsList();
int count = participantList->GetCount();
for (int i = 0; i < count; i++) {
    unsigned int userId = participantList->GetItem(i);
    // Use userId...
}
```
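
Copying the items into a `std::vector` gives you a snapshot of the list. The sketch below models only `GetCount()` and `GetItem()`; `IMockList`, `MockList`, and `ToVector` are hypothetical.

```cpp
#include <cstddef>
#include <utility>
#include <vector>

// Hypothetical stand-in for IList<T>
template <typename T>
class IMockList {
public:
    virtual ~IMockList() = default;
    virtual int GetCount() = 0;
    virtual T GetItem(int index) = 0;
};

template <typename T>
class MockList : public IMockList<T> {
public:
    explicit MockList(std::vector<T> items) : items_(std::move(items)) {}
    int GetCount() override { return static_cast<int>(items_.size()); }
    T GetItem(int index) override { return items_[static_cast<std::size_t>(index)]; }
private:
    std::vector<T> items_;
};

// Copies the list into a vector; a null list yields an empty vector
template <typename T>
std::vector<T> ToVector(IMockList<T>* list) {
    std::vector<T> result;
    if (!list) return result;
    const int count = list->GetCount();
    for (int i = 0; i < count; i++) result.push_back(list->GetItem(i));
    return result;
}
```

For lists of pointers such as `IList<IUserAudioStatus*>`, this copies only the pointers.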

---

## Troubleshooting

### Controller is nullptr

**Cause**: The feature is not available for this SDK app type or meeting state

**Solution**:
- Check that you're in a meeting (`MEETING_STATUS_INMEETING`)
- Verify SDK app permissions in the Zoom Marketplace
- Check your role: some controllers are only available to hosts/co-hosts

### SetEvent() Does Nothing

**Cause**: No Windows message loop is running, so the SDK cannot deliver callbacks to your listener

**Solution**: See [Windows Message Loop Guide](../troubleshooting/windows-message-loop.md)
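
The failure mode can be modeled with a plain queue: events are posted, but no listener runs until something drains the queue. This is a portable simplification of the Win32 message loop, not the SDK's internal dispatch; `MockMessageQueue` is hypothetical.

```cpp
#include <functional>
#include <queue>
#include <utility>

// Hypothetical model of a thread's message queue
class MockMessageQueue {
public:
    // Producer side: the callback is stored, not executed
    void Post(std::function<void()> callback) { pending_.push(std::move(callback)); }

    // Application side: runs everything queued and returns how many callbacks ran
    int Pump() {
        int dispatched = 0;
        while (!pending_.empty()) {
            std::function<void()> callback = std::move(pending_.front());
            pending_.pop();
            callback();
            ++dispatched;
        }
        return dispatched;
    }

private:
    std::queue<std::function<void()>> pending_;
};
```

An application that never calls `Pump()` registers its listener successfully but never sees an event, which matches the symptom.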

### Methods Return SDKERR_WRONG_USAGE

**Cause**: The method was called in the wrong meeting state or without the required permissions

**Solution**:
- Check the method's documentation for prerequisites
- Verify you're in the correct meeting state
- Check whether you're host/co-host (if required)
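
One way to avoid calling controllers too early is to queue setup work and release it from the meeting status callback. A minimal sketch, assuming the status callback reports a value equivalent to `MEETING_STATUS_INMEETING`; `MockStatus` and `InMeetingGate` are hypothetical.

```cpp
#include <functional>
#include <utility>
#include <vector>

// Hypothetical stand-in for the SDK's meeting status enum
enum class MockStatus { Connecting, InMeeting, Ended };

class InMeetingGate {
public:
    // Runs the task now if in a meeting, otherwise defers it
    void RunWhenInMeeting(std::function<void()> task) {
        if (inMeeting_) task();
        else pending_.push_back(std::move(task));
    }

    // Call this from the meeting status callback
    void OnStatusChanged(MockStatus status) {
        inMeeting_ = (status == MockStatus::InMeeting);
        if (!inMeeting_) return;
        std::vector<std::function<void()>> ready;
        ready.swap(pending_);  // Each deferred task runs only once
        for (auto& task : ready) task();
    }

private:
    bool inMeeting_ = false;
    std::vector<std::function<void()>> pending_;
};
```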

---

## Summary: The Universal Formula

```
1. Read header file → Find I[Feature]Controller and I[Feature]Event
2. Implement event listener → Inherit I[Feature]Event, implement all methods
3. Get controller → meetingService->Get[Feature]Controller()
4. Register listener → controller->SetEvent(new YourListener())
5. Use features → Call controller methods
```

**This pattern works for ALL 35+ controllers!**

---

## Next Steps

- Browse all available controllers: `SDK/x64/h/meeting_service_interface.h` (lines 1103-1314)
- Pick a feature you want to implement
- Find its header in `SDK/x64/h/meeting_service_components/`
- Follow the universal pattern above

---

## Related Documentation

- [Interface Methods Guide](../references/interface-methods.md) - How to implement event listeners
- [Authentication Pattern](../examples/authentication-pattern.md) - How to get meetingService
- [Raw Video Capture](../examples/raw-video-capture.md) - Example using recording controller
- [Windows Message Loop](../troubleshooting/windows-message-loop.md) - Required for callbacks

---

**Last Updated**: Based on Zoom Windows Meeting SDK v6.7.2.26830
