# Singleton Hierarchy: Navigation Guide

## Overview

The Zoom Windows Meeting SDK uses a **service locator pattern**: a tree of singletons that you navigate from root services down to specific features. Global factory functions create the root services; below them, you don't construct controllers or helpers, you call getters to reach them.

```
You want to...              You navigate to...
─────────────────────────────────────────────────────
Mute audio                  IMeetingService → IMeetingAudioController
Create breakout rooms       IMeetingService → IMeetingBOController → IBOCreator
Control remote camera       IMeetingService → IMeetingVideoController → IMeetingCameraHelper
Start live stream           IMeetingService → IMeetingLiveStreamController
Add Q&A questions           IMeetingService → IMeetingQAController
Enable interpretation       IMeetingService → IMeetingInterpretationController
Batch invite contacts       IAuthService → INotificationServiceHelper → IPresenceHelper → IBatchRequestContactHelper
```
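
The navigation idea can be sketched without the SDK. In this minimal model, `FakeMeetingService`, `FakeAudioController`, and their methods are hypothetical stand-ins, not Zoom types. It assumes the parent owns each controller and hands out the same non-owning pointer on every call.

```cpp
#include <cassert>
#include <set>

// Hypothetical stand-in for a Level 2 controller (not a Zoom SDK type).
class FakeAudioController {
public:
    FakeAudioController(const FakeAudioController&) = delete;
    FakeAudioController& operator=(const FakeAudioController&) = delete;

    void Mute(unsigned int userId) { muted_.insert(userId); }
    bool IsMuted(unsigned int userId) const { return muted_.count(userId) > 0; }

private:
    friend class FakeMeetingService;
    FakeAudioController() = default;  // private: only the service can construct it
    std::set<unsigned int> muted_;
};

// Hypothetical stand-in for a Level 1 service.
class FakeMeetingService {
public:
    // Assumption: the service owns the controller; callers borrow the pointer.
    FakeAudioController* GetAudioController() { return &audio_; }

private:
    FakeAudioController audio_;
};

void LocatorExample() {
    FakeMeetingService service;
    service.GetAudioController()->Mute(42);
    // A second lookup reaches the same instance, so the state is visible.
    assert(service.GetAudioController()->IsMuted(42));
}
```

Under this ownership model, application code never calls `delete` on a controller pointer.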

---

## Complete Hierarchy (4 Levels Deep)

```
Level 0: Global Factory Functions (zoom_sdk.h)
│
├─► Level 1: IAuthService
│   ├─► Level 2: IDirectShareServiceHelper                              [LEAF]
│   └─► Level 2: INotificationServiceHelper
│       └─► Level 3: IPresenceHelper
│           └─► Level 4: IBatchRequestContactHelper                     [LEAF - MAX DEPTH]
│
├─► Level 1: IMeetingService
│   │
│   │   ══════════════════════════════════════════════════════════════
│   │   CROSS-PLATFORM CONTROLLERS (All platforms)
│   │   ══════════════════════════════════════════════════════════════
│   │
│   ├─► Level 2: IMeetingVideoController
│   │   ├─► Level 3: IMeetingCameraHelper                               [LEAF]
│   │   ├─► Level 3: ISetVideoOrderHelper                               [LEAF - Windows]
│   │   └─► Level 3: ICameraController                                  [LEAF - Windows]
│   │
│   ├─► Level 2: IMeetingAudioController                                [LEAF]
│   ├─► Level 2: IMeetingShareController                                [LEAF]
│   ├─► Level 2: IMeetingChatController                                 [LEAF]
│   ├─► Level 2: IMeetingRecordingController                            [LEAF]
│   ├─► Level 2: IMeetingParticipantsController                         [LEAF]
│   ├─► Level 2: IMeetingWaitingRoomController                          [LEAF]
│   ├─► Level 2: IMeetingWebinarController                              [LEAF]
│   ├─► Level 2: IMeetingRawArchivingController                         [LEAF]
│   ├─► Level 2: IMeetingReminderController                             [LEAF]
│   ├─► Level 2: IMeetingEncryptionController                           [LEAF]
│   ├─► Level 2: IMeetingConfiguration                                  [LEAF]
│   ├─► Level 2: IListFactory                                           [LEAF - utility]
│   │
│   ├─► Level 2: IMeetingBOController (Breakout Rooms)
│   │   ├─► Level 3: IBOCreator
│   │   │   └─► Level 4: IBatchCreateBOHelper                           [LEAF - MAX DEPTH]
│   │   ├─► Level 3: IBOAdmin                                           [LEAF]
│   │   ├─► Level 3: IBOAssistant                                       [LEAF]
│   │   ├─► Level 3: IBOAttendee                                        [LEAF]
│   │   └─► Level 3: IBOData                                            [LEAF]
│   │
│   ├─► Level 2: IMeetingAICompanionController
│   │   ├─► Level 3: IMeetingSmartSummaryHelper                         [LEAF - DEPRECATED]
│   │   ├─► Level 3: IMeetingAICompanionSmartSummaryHelper              [LEAF]
│   │   └─► Level 3: IMeetingAICompanionQueryHelper                     [LEAF]
│   │
│   │   ══════════════════════════════════════════════════════════════
│   │   WINDOWS-ONLY CONTROLLERS (#if defined(WIN32))
│   │   ══════════════════════════════════════════════════════════════
│   │
│   ├─► Level 2: IMeetingUIController                                   [LEAF - Windows]
│   │
│   ├─► Level 2: IAnnotationController
│   │   └─► Level 3: ICustomizedAnnotationController                    [LEAF - Custom UI]
│   │
│   ├─► Level 2: IMeetingRemoteController                               [LEAF - Windows]
│   ├─► Level 2: IMeetingH323Helper                                     [LEAF - Windows]
│   ├─► Level 2: IMeetingPhoneHelper                                    [LEAF - Windows]
│   ├─► Level 2: IMeetingLiveStreamController                           [LEAF - Windows]
│   ├─► Level 2: IClosedCaptionController                               [LEAF - Windows]
│   ├─► Level 2: IZoomRealNameAuthMeetingHelper                         [LEAF - Windows]
│   ├─► Level 2: IMeetingQAController                                   [LEAF - Windows]
│   ├─► Level 2: IMeetingInterpretationController                       [LEAF - Windows]
│   ├─► Level 2: IMeetingSignInterpretationController                   [LEAF - Windows]
│   ├─► Level 2: IEmojiReactionController                               [LEAF - Windows]
│   ├─► Level 2: IMeetingAANController                                  [LEAF - Windows]
│   ├─► Level 2: IMeetingWhiteboardController                           [LEAF - Windows]
│   ├─► Level 2: IMeetingDocsController                                 [LEAF - Windows]
│   ├─► Level 2: IMeetingPollingController                              [LEAF - Windows]
│   ├─► Level 2: IMeetingRemoteSupportController                        [LEAF - Windows]
│   ├─► Level 2: IMeetingIndicatorController                            [LEAF - Windows]
│   ├─► Level 2: IMeetingProductionStudioController                     [LEAF - Windows]
│   │
│   └─► Level 2: ICustomImmersiveController
│       └─► Level 3: ICustomImmersivePreLayoutHelper                    [LEAF]
│
├─► Level 1: ISettingService
│   ├─► Level 2: IGeneralSettingContext                                 [LEAF]
│   ├─► Level 2: IAudioSettingContext                                   [LEAF]
│   ├─► Level 2: IVideoSettingContext                                   [LEAF]
│   ├─► Level 2: IRecordingSettingContext                               [LEAF]
│   ├─► Level 2: IShareSettingContext                                   [LEAF]
│   ├─► Level 2: IStatisticSettingContext                               [LEAF]
│   └─► Level 2: IWallpaperSettingContext                               [LEAF]
│
├─► Level 1: INetworkConnectionHelper                                   [LEAF]
│
└─► Level 1: ICustomizedUIMgr (Custom UI Mode)
    ├─► Level 2: ICustomizedVideoContainer (factory-created)
    ├─► Level 2: ICustomizedShareRender (factory-created)
    └─► Level 2: ICustomizedImmersiveContainer (factory-created)
```

---

## Controller Reference by Feature Domain

Every getter in the two tables below is a method on `IMeetingService`.

### Cross-Platform Controllers

| Controller | Getter Method | Purpose |
|------------|---------------|---------|
| `IMeetingVideoController` | `GetMeetingVideoController()` | Video on/off, spotlight, pin, virtual background |
| `IMeetingAudioController` | `GetMeetingAudioController()` | Mute/unmute, VoIP, audio device selection |
| `IMeetingShareController` | `GetMeetingShareController()` | Screen/app sharing, share settings |
| `IMeetingChatController` | `GetMeetingChatController()` | In-meeting chat, file transfer |
| `IMeetingRecordingController` | `GetMeetingRecordingController()` | Local/cloud recording control |
| `IMeetingParticipantsController` | `GetMeetingParticipantsController()` | User list, rename, remove, roles |
| `IMeetingWaitingRoomController` | `GetMeetingWaitingRoomController()` | Admit/deny users, waiting room settings |
| `IMeetingWebinarController` | `GetMeetingWebinarController()` | Webinar-specific controls, panelists |
| `IMeetingRawArchivingController` | `GetMeetingRawArchivingController()` | Raw archiving for compliance |
| `IMeetingReminderController` | `GetMeetingReminderController()` | Meeting reminders and notifications |
| `IMeetingEncryptionController` | `GetInMeetingEncryptionController()` | E2E encryption status |
| `IMeetingConfiguration` | `GetMeetingConfiguration()` | Meeting behavior configuration |
| `IMeetingBOController` | `GetMeetingBOController()` | Breakout rooms (has Level 3 helpers) |
| `IMeetingAICompanionController` | `GetMeetingAICompanionController()` | AI Companion features (has Level 3 helpers) |
| `IListFactory` | `GetListFactory()` | Factory for creating SDK list objects |

### Windows-Only Controllers

| Controller | Getter Method | Purpose |
|------------|---------------|---------|
| `IMeetingUIController` | `GetUIController()` | SDK UI window control, toolbar customization |
| `IAnnotationController` | `GetAnnotationController()` | Drawing/annotation on shared content |
| `IMeetingRemoteController` | `GetMeetingRemoteController()` | Remote control of shared content |
| `IMeetingH323Helper` | `GetH323Helper()` | H.323/SIP room system integration |
| `IMeetingPhoneHelper` | `GetMeetingPhoneHelper()` | PSTN dial-in/dial-out |
| `IMeetingLiveStreamController` | `GetMeetingLiveStreamController()` | YouTube/Facebook/custom RTMP streaming |
| `IClosedCaptionController` | `GetMeetingClosedCaptionController()` | Closed captions, live transcription |
| `IZoomRealNameAuthMeetingHelper` | `GetMeetingRealNameAuthController()` | China real-name authentication |
| `IMeetingQAController` | `GetMeetingQAController()` | Webinar Q&A feature |
| `IMeetingInterpretationController` | `GetMeetingInterpretationController()` | Language interpretation channels |
| `IMeetingSignInterpretationController` | `GetMeetingSignInterpretationController()` | Sign language interpretation |
| `IEmojiReactionController` | `GetMeetingEmojiReactionController()` | Emoji reactions (👍 🎉 etc.) |
| `IMeetingAANController` | `GetMeetingAANController()` | Advanced Audio Networking |
| `ICustomImmersiveController` | `GetMeetingImmersiveController()` | Immersive view/scenes (has Level 3 helper) |
| `IMeetingWhiteboardController` | `GetMeetingWhiteboardController()` | Collaborative whiteboard |
| `IMeetingDocsController` | `GetMeetingDocsController()` | In-meeting document sharing |
| `IMeetingPollingController` | `GetMeetingPollingController()` | Polls and quizzes |
| `IMeetingRemoteSupportController` | `GetMeetingRemoteSupportController()` | Remote support features |
| `IMeetingIndicatorController` | `GetMeetingIndicatorController()` | UI indicators and status |
| `IMeetingProductionStudioController` | `GetMeetingProductionStudioController()` | Production studio/broadcast features |

---

## When to Use Each Level

| Level | When | Example |
|-------|------|---------|
| **Level 1** | App startup, before joining | `CreateMeetingService()`, `CreateAuthService()` |
| **Level 2** | After joining meeting, for features | `meetingService->GetMeetingAudioController()` |
| **Level 3** | For specialized sub-features | `boController->GetBOCreatorHelper()` |
| **Level 4** | For batch/bulk operations | `boCreator->GetBatchCreateBOHelper()` |

---

## How to Use (Universal Pattern)

Every feature follows the **same 3-step pattern**:

```cpp
// Step 1: Navigate to the controller (singleton)
IMeetingAudioController* audioCtrl = meetingService->GetMeetingAudioController();

// Step 2: Register event listener (observer pattern)
audioCtrl->SetEvent(new MyAudioEventListener());

// Step 3: Call methods
audioCtrl->MuteAudio(userId, true);
```
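
One way to set up the listener is to create it from a feature object. The sketch below uses hypothetical types (`AudioEvents`, `FakeAudioController`, `RecordingListener`, `AudioFeature`). The listener is created with `new`, and in this sketch the fake controller handles cleanup.

```cpp
#include <cassert>
#include <memory>
#include <vector>

// Hypothetical event interface and controller (not Zoom SDK types).
struct AudioEvents {
    virtual ~AudioEvents() = default;
    virtual void OnMuted(unsigned int userId) = 0;
};

class FakeAudioController {
public:
    // The fake controller takes ownership of the listener.
    void SetEvent(AudioEvents* listener) { listener_.reset(listener); }
    void Mute(unsigned int userId) {
        if (listener_) listener_->OnMuted(userId);
    }

private:
    std::unique_ptr<AudioEvents> listener_;
};

// Records every user ID reported through the callback.
struct RecordingListener : AudioEvents {
    std::vector<unsigned int> muted;
    void OnMuted(unsigned int userId) override { muted.push_back(userId); }
};

// Creates the listener with `new` and registers it on construction.
class AudioFeature {
public:
    explicit AudioFeature(FakeAudioController* ctrl) : ctrl_(ctrl) {
        if (ctrl_) {
            listener_ = new RecordingListener();
            ctrl_->SetEvent(listener_);  // Step 2
        }
    }
    AudioFeature(const AudioFeature&) = delete;
    AudioFeature& operator=(const AudioFeature&) = delete;

    bool Mute(unsigned int userId) {
        if (!ctrl_) return false;
        ctrl_->Mute(userId);  // Step 3
        return true;
    }
    std::vector<unsigned int> MutedUsers() const {
        return listener_ ? listener_->muted : std::vector<unsigned int>{};
    }

private:
    FakeAudioController* ctrl_;
    RecordingListener* listener_ = nullptr;  // not deleted here
};

void ListenerExample() {
    FakeAudioController ctrl;  // stands in for the result of Step 1
    AudioFeature audio(&ctrl);
    audio.Mute(42);
    assert(audio.MutedUsers().size() == 1);
}
```

Use the feature object only while the controller pointer is still valid, since its methods call into the controller.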

---

## Examples by Depth

### Level 2 - Basic Feature (Audio)

```cpp
// Get controller
IMeetingAudioController* audioCtrl = meetingService->GetMeetingAudioController();

// Use it
audioCtrl->JoinVoip();
audioCtrl->MuteAudio(0, true);  // 0 = self
```

### Level 3 - Sub-Feature (Breakout Room Creation)

```cpp
// Navigate: Level 1 → Level 2 → Level 3
IMeetingBOController* boCtrl = meetingService->GetMeetingBOController();
IBOCreator* creator = boCtrl->GetBOCreatorHelper();

// Use it
creator->CreateBreakoutRoom(L"Room 1");
creator->AssignUserToBO(strUserID, strBOID);
```

### Level 4 - Batch Operations (Bulk Room Creation)

```cpp
// Navigate: Level 1 → Level 2 → Level 3 → Level 4
IMeetingBOController* boCtrl = meetingService->GetMeetingBOController();
IBOCreator* creator = boCtrl->GetBOCreatorHelper();
IBatchCreateBOHelper* batch = creator->GetBatchCreateBOHelper();

// Use it (transaction pattern)
batch->CreateBOTransactionBegin();
batch->AddNewBoToList(L"Room 1");
batch->AddNewBoToList(L"Room 2");
batch->AddNewBoToList(L"Room 3");
batch->CreateBoTransactionCommit();  // Creates all 3 at once
```

---

## Why the Hierarchy Exists

| Depth | Design Purpose |
|-------|----------------|
| **Level 1** (Services) | Lifecycle management - created once, destroyed at cleanup |
| **Level 2** (Controllers) | Feature grouping - one controller per domain |
| **Level 3** (Helpers) | Specialization - sub-features (e.g. camera control) and role-based access (e.g. different breakout room helpers for host vs attendee) |
| **Level 4** (Batch) | Performance optimization - bulk ops instead of N individual calls |
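
The "created once, destroyed at cleanup" rule for Level 1 maps naturally onto RAII. This is a minimal sketch with hypothetical names (`FakeService`, `CreateFakeService`, `DestroyFakeService`, `MakeService`); it assumes a factory that fills an out-parameter and has a matching destroy function.

```cpp
#include <cassert>
#include <memory>

// Hypothetical factory pair modeling a Level 1 service (not Zoom SDK calls).
enum class Status { Ok, Failed };
struct FakeService {};

int g_liveServices = 0;  // counts live services so the cleanup is observable

Status CreateFakeService(FakeService** out) {
    if (!out) return Status::Failed;
    *out = new FakeService();
    ++g_liveServices;
    return Status::Ok;
}

void DestroyFakeService(FakeService* service) {
    delete service;
    --g_liveServices;
}

// unique_ptr calls this deleter (only for non-null pointers) instead of delete.
struct ServiceDeleter {
    void operator()(FakeService* service) const { DestroyFakeService(service); }
};
using ServiceHandle = std::unique_ptr<FakeService, ServiceDeleter>;

// Returns an owning handle, or an empty one if creation failed.
ServiceHandle MakeService() {
    FakeService* raw = nullptr;
    if (CreateFakeService(&raw) != Status::Ok) return ServiceHandle();
    return ServiceHandle(raw);
}

void LifecycleExample() {
    {
        ServiceHandle service = MakeService();
        assert(service && g_liveServices == 1);
    }  // leaving the scope destroys the service exactly once
    assert(g_liveServices == 0);
}
```

Only objects you created through a factory belong in an owning handle; pointers returned by getters stay raw and borrowed.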

---

## Practical Rules

### 1. Don't Cache Too Early

Controller getters can return `nullptr` when you are not yet in a meeting:

```cpp
// WRONG - cached before meeting joined
IMeetingAudioController* audioCtrl = meetingService->GetMeetingAudioController();
meetingService->Join(joinParam);
audioCtrl->MuteAudio(0, true);  // audioCtrl might be nullptr!

// RIGHT - get after joining
meetingService->Join(joinParam);
// ... wait for MEETING_STATUS_INMEETING callback ...
IMeetingAudioController* audioCtrl = meetingService->GetMeetingAudioController();
if (audioCtrl) {
    audioCtrl->MuteAudio(0, true);
}
```
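
One possible way to implement the "wait for the callback" step is to queue work until the in-meeting status arrives. `InMeetingGate` and `FakeStatus` are hypothetical helpers, and the sketch assumes status callbacks and queued actions run on the same thread (it has no locking).

```cpp
#include <cassert>
#include <functional>
#include <utility>
#include <vector>

// Hypothetical subset of meeting states (not the SDK's enum).
enum class FakeStatus { Connecting, InMeeting, Ended };

// Hypothetical helper; assumption: used from a single thread.
class InMeetingGate {
public:
    // Runs the action now if in a meeting, otherwise queues it.
    void RunWhenInMeeting(std::function<void()> action) {
        if (inMeeting_) {
            action();
        } else {
            pending_.push_back(std::move(action));
        }
    }

    // Call this from your meeting status listener.
    void OnStatusChanged(FakeStatus status) {
        inMeeting_ = (status == FakeStatus::InMeeting);
        if (status == FakeStatus::Ended) pending_.clear();  // drop stale work
        if (!inMeeting_) return;

        // Swap the queue out first so each action runs only once.
        std::vector<std::function<void()>> ready;
        ready.swap(pending_);
        for (auto& action : ready) action();
    }

private:
    bool inMeeting_ = false;
    std::vector<std::function<void()>> pending_;
};

void GateExample() {
    InMeetingGate gate;
    int muteCalls = 0;
    // In real code, the lambda would fetch the controller and then mute.
    gate.RunWhenInMeeting([&muteCalls] { ++muteCalls; });
    gate.OnStatusChanged(FakeStatus::Connecting);
    assert(muteCalls == 0);
    gate.OnStatusChanged(FakeStatus::InMeeting);
    assert(muteCalls == 1);
}
```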

### 2. Re-get After State Changes

After joining or leaving a meeting, call the getters again; pointers obtained earlier may no longer be valid.
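
A simple way to avoid stale pointers is to look the controller up at each use instead of storing it. The sketch below uses hypothetical types (`FakeMeetingService`, `FakeAudioController`, `WithAudio`) and assumes the worst case, where the controller is destroyed on leave and recreated on join.

```cpp
#include <cassert>
#include <memory>

// Hypothetical controller tagged with the meeting session that created it.
struct FakeAudioController {
    explicit FakeAudioController(int s) : session(s) {}
    int session;
};

// Hypothetical service; assumption: the controller lives for one meeting only.
class FakeMeetingService {
public:
    void Join() { audio_ = std::make_unique<FakeAudioController>(++sessions_); }
    void Leave() { audio_.reset(); }
    FakeAudioController* GetAudioController() { return audio_.get(); }

private:
    int sessions_ = 0;
    std::unique_ptr<FakeAudioController> audio_;
};

// Fetches the current controller and runs the action only if one exists.
template <typename Action>
bool WithAudio(FakeMeetingService& service, Action action) {
    FakeAudioController* ctrl = service.GetAudioController();
    if (!ctrl) return false;
    action(*ctrl);
    return true;
}

void RegetExample() {
    FakeMeetingService service;
    int seen = 0;
    auto record = [&seen](FakeAudioController& ctrl) { seen = ctrl.session; };

    service.Join();
    service.Leave();
    assert(!WithAudio(service, record));  // no meeting, so nothing is dereferenced

    service.Join();
    WithAudio(service, record);
    assert(seen == 2);  // reached the second meeting's controller
}
```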

### 3. Check for nullptr

Some helpers are only available to hosts; for other roles the getter returns `nullptr`:

```cpp
IBOCreator* creator = boCtrl->GetBOCreatorHelper();
if (creator) {
    // Only hosts get a valid creator
    creator->CreateBreakoutRoom(L"Room 1");
}
```

### 4. Batch When Possible

Level 4 helpers exist specifically for performance:

```cpp
// roomNames holds 10 wide-string room names

// SLOW - 10 individual calls
for (int i = 0; i < 10; i++) {
    creator->CreateBreakoutRoom(roomNames[i]);
}

// FAST - 1 batch transaction
IBatchCreateBOHelper* batch = creator->GetBatchCreateBOHelper();
if (batch) {
    batch->CreateBOTransactionBegin();
    for (int i = 0; i < 10; i++) {
        batch->AddNewBoToList(roomNames[i]);
    }
    batch->CreateBoTransactionCommit();
}
```
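
The begin/add/commit flow is easier to reuse when each step's result is checked. This sketch uses a hypothetical `FakeBatchHelper` and `CreateRoomsInBatch`; the fake helper creates all the rooms at once on commit, and each of its steps reports success as a `bool`.

```cpp
#include <cassert>
#include <string>
#include <vector>

// Hypothetical batch helper (not a Zoom SDK type).
class FakeBatchHelper {
public:
    bool Begin() {
        staged_.clear();  // discard anything left from an abandoned transaction
        open_ = true;
        return true;
    }
    bool Add(const std::wstring& name) {
        if (!open_ || name.empty()) return false;
        staged_.push_back(name);
        return true;
    }
    bool Commit() {
        if (!open_) return false;
        rooms.insert(rooms.end(), staged_.begin(), staged_.end());
        open_ = false;
        return true;
    }

    std::vector<std::wstring> rooms;

private:
    bool open_ = false;
    std::vector<std::wstring> staged_;
};

// Commits only if the helper exists and every name was staged successfully.
bool CreateRoomsInBatch(FakeBatchHelper* batch, const std::vector<std::wstring>& names) {
    if (!batch || !batch->Begin()) return false;
    for (const auto& name : names) {
        if (!batch->Add(name)) return false;
    }
    return batch->Commit();
}

void BatchExample() {
    FakeBatchHelper batch;
    CreateRoomsInBatch(&batch, {L"Room 1", L"Room 2", L"Room 3"});
    assert(batch.rooms.size() == 3);
}
```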

---

## Deepest Paths (Maximum Depth = 4)

| Path | Use Case |
|------|----------|
| `IMeetingService` → `IMeetingBOController` → `IBOCreator` → `IBatchCreateBOHelper` | Bulk breakout room creation |
| `IAuthService` → `INotificationServiceHelper` → `IPresenceHelper` → `IBatchRequestContactHelper` | Bulk contact operations |
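
On paths this deep, any hop can yield `nullptr`. A small null-propagating helper is one way to avoid nested checks. `Navigate` and the `Fake*` types are hypothetical, and the sketch assumes zero-argument getters that return pointers (C++14 or later).

```cpp
#include <cassert>

// Base case: no getters left, return the node reached so far.
template <typename T>
T* Navigate(T* node) {
    return node;
}

// Hypothetical helper: calls each getter in turn, passing nullptr down the chain.
template <typename T, typename Getter, typename... Rest>
auto Navigate(T* node, Getter getter, Rest... rest) {
    using Next = decltype((node->*getter)());
    Next next = node ? (node->*getter)() : nullptr;
    return Navigate(next, rest...);
}

// Hypothetical four-level path modeled on the breakout room hierarchy.
struct FakeBatchHelper {};
struct FakeCreator {
    FakeBatchHelper batch;
    FakeBatchHelper* GetBatchHelper() { return &batch; }
};
struct FakeBOController {
    bool isHost = false;
    FakeCreator creator;
    FakeCreator* GetCreator() { return isHost ? &creator : nullptr; }
};
struct FakeMeetingService {
    FakeBOController bo;
    FakeBOController* GetBOController() { return &bo; }
};

FakeBatchHelper* FindBatchHelper(FakeMeetingService* service) {
    return Navigate(service, &FakeMeetingService::GetBOController,
                    &FakeBOController::GetCreator, &FakeCreator::GetBatchHelper);
}

void NavigateExample() {
    FakeMeetingService service;
    assert(FindBatchHelper(&service) == nullptr);  // non-host: stops at Level 3
    service.bo.isHost = true;
    assert(FindBatchHelper(&service) != nullptr);
}
```

Getters that take parameters, including defaulted ones, need an explicit call instead, because a pointer to member does not carry default arguments.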

---

## Quick Reference: Common Navigation Paths

### Core Meeting Features

| Feature | Navigation Path |
|---------|-----------------|
| Audio control | `IMeetingService` → `GetMeetingAudioController()` |
| Video control | `IMeetingService` → `GetMeetingVideoController()` |
| Screen sharing | `IMeetingService` → `GetMeetingShareController()` |
| Chat | `IMeetingService` → `GetMeetingChatController()` |
| Recording | `IMeetingService` → `GetMeetingRecordingController()` |
| Participants | `IMeetingService` → `GetMeetingParticipantsController()` |
| Waiting room | `IMeetingService` → `GetMeetingWaitingRoomController()` |
| Breakout rooms | `IMeetingService` → `GetMeetingBOController()` → `GetBO*Helper()` |
| AI Companion | `IMeetingService` → `GetMeetingAICompanionController()` |
| AI Smart Summary | `IMeetingService` → `GetMeetingAICompanionController()` → `GetMeetingAICompanionSmartSummaryHelper()` |
| AI Query | `IMeetingService` → `GetMeetingAICompanionController()` → `GetMeetingAICompanionQueryHelper()` |
| Remote camera | `IMeetingService` → `GetMeetingVideoController()` → `GetMeetingCameraHelper()` |
| Video order (gallery, Windows only) | `IMeetingService` → `GetMeetingVideoController()` → `GetSetVideoOrderHelper()` |
| Local camera device (Windows only) | `IMeetingService` → `GetMeetingVideoController()` → `GetMyCameraController()` |

### Windows-Only Features

| Feature | Navigation Path |
|---------|-----------------|
| Live streaming | `IMeetingService` → `GetMeetingLiveStreamController()` |
| Q&A (webinars) | `IMeetingService` → `GetMeetingQAController()` |
| Interpretation | `IMeetingService` → `GetMeetingInterpretationController()` |
| Sign language | `IMeetingService` → `GetMeetingSignInterpretationController()` |
| Closed captions | `IMeetingService` → `GetMeetingClosedCaptionController()` |
| Annotations | `IMeetingService` → `GetAnnotationController()` |
| Annotations (Custom UI) | `IMeetingService` → `GetAnnotationController()` → `GetCustomizedAnnotationController()` |
| Emoji reactions | `IMeetingService` → `GetMeetingEmojiReactionController()` |
| Polling | `IMeetingService` → `GetMeetingPollingController()` |
| Whiteboard | `IMeetingService` → `GetMeetingWhiteboardController()` |
| Docs | `IMeetingService` → `GetMeetingDocsController()` |
| H.323/SIP | `IMeetingService` → `GetH323Helper()` |
| Phone dial-in/out | `IMeetingService` → `GetMeetingPhoneHelper()` |
| Remote control | `IMeetingService` → `GetMeetingRemoteController()` |
| Immersive view | `IMeetingService` → `GetMeetingImmersiveController()` |
| UI control | `IMeetingService` → `GetUIController()` |

### Settings & Pre-Meeting

| Feature | Navigation Path |
|---------|-----------------|
| Audio settings | `ISettingService` → `GetAudioSettings()` |
| Video settings | `ISettingService` → `GetVideoSettings()` |
| Recording settings | `ISettingService` → `GetRecordingSettings()` |
| Share settings | `ISettingService` → `GetShareSettings()` |
| Presence/contacts | `IAuthService` → `GetNotificationServiceHelper()` → `GetPresenceHelper()` |

---

## Deprecated Controllers & Helpers

| Deprecated | Replacement |
|------------|-------------|
| `IMeetingSmartSummaryController` | Use `IMeetingAICompanionController` |
| `IMeetingSmartSummaryHelper` | Use `IMeetingAICompanionSmartSummaryHelper` via `GetMeetingAICompanionSmartSummaryHelper()` |

---

## Platform Availability Summary

| Category | Count | Platform |
|----------|-------|----------|
| Cross-platform controllers | 15 | Windows, macOS, Linux |
| Windows-only controllers | 20 | Windows only (`#if defined(WIN32)`) |
| **Total** | **35** | — |

> **Note**: When developing cross-platform apps, use `#if defined(WIN32)` guards around Windows-only controller access.
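
A minimal sketch of such a guard, using hypothetical names (`FakeMeetingService`, `FakeLiveStreamController`, `StartStream`, `FeatureResult`). It assumes the Windows-only getter is not declared at all on other platforms, so the call must be removed by the preprocessor rather than skipped at run time.

```cpp
#include <cassert>
#include <string>

// Hypothetical Windows-only controller (not a Zoom SDK type).
struct FakeLiveStreamController {
    bool Start(const std::string& url) { return !url.empty(); }
};

struct FakeMeetingService {
#if defined(WIN32)
    // Assumption: this getter only exists in Windows builds.
    FakeLiveStreamController liveStream;
    FakeLiveStreamController* GetLiveStreamController() { return &liveStream; }
#endif
};

enum class FeatureResult { Ok, Failed, Unsupported };

// Same signature on every platform; the guard stays inside this one function.
FeatureResult StartStream(FakeMeetingService& service, const std::string& url) {
#if defined(WIN32)
    FakeLiveStreamController* ctrl = service.GetLiveStreamController();
    return (ctrl && ctrl->Start(url)) ? FeatureResult::Ok : FeatureResult::Failed;
#else
    (void)service;  // unused on non-Windows builds
    (void)url;
    return FeatureResult::Unsupported;
#endif
}

void GuardExample() {
    FakeMeetingService service;
    // An empty URL fails on Windows and is unsupported elsewhere; it is never Ok.
    assert(StartStream(service, "") != FeatureResult::Ok);
}
```

MSVC predefines `_WIN32`, while `WIN32` normally comes from project settings or the Windows headers, so confirm it is defined before the SDK headers are included.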

---

## Related Documentation

- [SDK Architecture Pattern](sdk-architecture-pattern.md) - The universal 3-step pattern
- [Custom UI Architecture](custom-ui-architecture.md) - Custom UI specific hierarchy
- [Breakout Rooms Example](../examples/breakout-rooms.md) - Level 3 helpers in action
- [Chat Example](../examples/chat.md) - IMeetingChatController usage
- [Captions/Transcription Example](../examples/captions-transcription.md) - IClosedCaptionController usage
- [Local Recording Example](../examples/local-recording.md) - IMeetingRecordingController usage
- [Video Advanced Example](../examples/video-advanced.md) - Camera control, video order (Level 3 helpers)
- [AI Companion Example](../examples/ai-companion.md) - Smart Summary, AI Query (Level 3 helpers)

---

**TL;DR**: The hierarchy is your navigation map. Start at a service, drill down to the feature you need (checking each pointer for `nullptr`), then call methods. Deeper levels = more specialized operations. Windows builds expose 20 additional controllers behind `#if defined(WIN32)`.
