# AI Companion Features: Smart Summary & Query

## Overview

`IMeetingAICompanionController` exposes three Level 3 sub-helpers (see [Singleton Hierarchy](../concepts/singleton-hierarchy.md)) for AI-powered meeting features:

| Helper | Getter | Status | Purpose |
|--------|--------|--------|---------|
| `IMeetingSmartSummaryHelper` | `GetMeetingSmartSummaryHelper()` | **DEPRECATED** | Legacy smart summary API |
| `IMeetingAICompanionSmartSummaryHelper` | `GetMeetingAICompanionSmartSummaryHelper()` | Current | AI-powered meeting summaries |
| `IMeetingAICompanionQueryHelper` | `GetMeetingAICompanionQueryHelper()` | Current | AI Q&A about meeting content |

---

## Navigation Path

```
IMeetingService
  └─► GetMeetingAICompanionController()
        ├─► GetMeetingSmartSummaryHelper()              // DEPRECATED
        ├─► GetMeetingAICompanionSmartSummaryHelper()   // Smart Summary
        └─► GetMeetingAICompanionQueryHelper()          // AI Query/Q&A
```

---

## Prerequisites

AI Companion features require:

1. The feature enabled in the Zoom account settings
2. Host privileges to start a feature directly (other participants send a request that the host or co-host approves or declines)
3. A meeting in progress (`MEETING_STATUS_INMEETING`)
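
These prerequisites can be sketched as a small gate for deciding which button to show. `AiPrerequisites`, `StartPath`, and `ChooseStartPath` are hypothetical names, not SDK types, and the sketch assumes your app already tracks the three inputs.

```cpp
#include <cassert>

// Hypothetical app-side types, not part of the Zoom SDK.
struct AiPrerequisites {
    bool featureEnabledInAccount;
    bool isHost;
    bool inMeeting;  // true when status is MEETING_STATUS_INMEETING
};

enum class StartPath { Unavailable, StartDirectly, RequestFromHost };

StartPath ChooseStartPath(const AiPrerequisites& p) {
    // Without a running meeting and an enabled feature, nothing can start.
    if (!p.inMeeting || !p.featureEnabledInAccount) {
        return StartPath::Unavailable;
    }
    // Hosts start directly; everyone else has to ask.
    return p.isHost ? StartPath::StartDirectly : StartPath::RequestFromHost;
}

void ChooseStartPathExample() {
    // A participant in a running meeting with the feature enabled.
    assert(ChooseStartPath({true, false, true}) == StartPath::RequestFromHost);
}
```

Treat this as a UI hint only; the SDK state callbacks remain the source of truth for what the current user can do.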

---

## 1. Smart Summary (IMeetingAICompanionSmartSummaryHelper)

Smart Summary produces AI-generated meeting summaries that capture key points, action items, and decisions.

### Get the Helper

```cpp
IMeetingAICompanionController* aiCtrl = meetingService->GetMeetingAICompanionController();
if (!aiCtrl) return;

IMeetingAICompanionSmartSummaryHelper* summaryHelper = 
    aiCtrl->GetMeetingAICompanionSmartSummaryHelper();
if (!summaryHelper) return;
```

### Set Up Event Handler

```cpp
class SmartSummaryEventHandler : public IMeetingAICompanionSmartSummaryHelperEvent {
public:
    void onSmartSummaryStateNotSupported() override {
        // Meeting doesn't support smart summary
        // Account may not have the feature enabled
    }
    
    void onSmartSummaryStateSupportedButDisabled(
        IMeetingEnableSmartSummaryHandler* handler) override 
    {
        // Feature supported but needs to be enabled
        if (handler) {
            if (handler->IsForRequest()) {
                // This is a request from another user
                // Host should decide whether to enable
            } else {
                // Current user can enable directly
                handler->EnableSmartSummary();
            }
        }
    }
    
    void onSmartSummaryStateEnabledButNotStarted(
        IMeetingStartSmartSummaryHandler* handler) override 
    {
        // Feature enabled, ready to start
        if (handler) {
            if (handler->IsForRequest()) {
                // Request from another user to start
            } else {
                // Can start directly
                handler->StartSmartSummary();
            }
        }
    }
    
    void onSmartSummaryStateStarted(
        IMeetingStopSmartSummaryHandler* handler) override 
    {
        // Smart summary is now active
        // handler is nullptr if current user can't stop it
        if (handler) {
            // Can stop if needed
            // handler->StopSmartSummary();
        }
    }
    
    void onFailedToStartSmartSummary(bool bTimeout) override {
        if (bTimeout) {
            // Request timed out
        } else {
            // Host/cohost declined the request
        }
    }
    
    void onSmartSummaryEnableRequestReceived(
        IMeetingApproveEnableSmartSummaryHandler* handler) override 
    {
        // Another user requested to enable smart summary
        // Host/cohost receives this callback
        if (handler) {
            unsigned int requesterId = handler->GetSenderUserID();
            // Approve or handle the request
            handler->ContinueApprove();
        }
    }
    
    void onSmartSummaryStartRequestReceived(
        IMeetingApproveStartSmartSummaryHandler* handler) override 
    {
        // Another user requested to start smart summary
        if (handler) {
            unsigned int requesterId = handler->GetSenderUserID();
            handler->Approve();  // or handler->Decline();
        }
    }
    
    void onSmartSummaryEnableActionCallback(
        IMeetingEnableSmartSummaryActionHandler* handler) override 
    {
        // Confirmation dialog for enabling smart summary
        if (handler) {
            const zchar_t* title = handler->GetTipTitle();
            const zchar_t* tip = handler->GetTipString();
            // Show title and tip in your UI, then act on the user's choice:
            handler->Confirm();  // or handler->Cancel();
        }
    }
};

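// Register the handler. SetEvent() takes a raw pointer, so the handler must
// outlive the registration; a local variable would dangle once the function returns.
static SmartSummaryEventHandler summaryHandler;
summaryHelper->SetEvent(&summaryHandler);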
```

---

## 2. AI Query (IMeetingAICompanionQueryHelper)

Ask questions about meeting content and get AI-generated answers.

### Get the Helper

```cpp
IMeetingAICompanionController* aiCtrl = meetingService->GetMeetingAICompanionController();
if (!aiCtrl) return;

IMeetingAICompanionQueryHelper* queryHelper = 
    aiCtrl->GetMeetingAICompanionQueryHelper();
if (!queryHelper) return;
```

### Set Up Event Handler

```cpp
class AIQueryEventHandler : public IMeetingAICompanionQueryHelperEvent {
public:
    void onQueryStateNotSupported() override {
        // Meeting doesn't support AI query
    }
    
    void onQueryStateSupportedButDisabled(
        IMeetingEnableQueryHandler* pHandler) override 
    {
        // Query supported but disabled
        if (pHandler && !pHandler->IsForRequest()) {
            pHandler->EnableQuery();
        }
    }
    
    void onQueryStateEnabledButNotStarted(
        IMeetingStartQueryHandler* pHandler) override 
    {
        // Query enabled, ready to start
        if (pHandler && !pHandler->IsForRequest()) {
            pHandler->StartMeetingQuery();
        }
    }
    
    void onQueryStateStarted(IMeetingSendQueryHandler* pHandler) override {
        // Query is active - can now send questions
        if (pHandler) {
            // Get suggested questions
            IList<const zchar_t*>* defaultQuestions = 
                pHandler->GetDefaultQueryQuestions();
            if (defaultQuestions) {
                for (int i = 0; i < defaultQuestions->GetCount(); i++) {
                    const zchar_t* question = defaultQuestions->GetItem(i);
                    // Display in UI
                }
            }
            
            // Check if we can send queries
            if (pHandler->CanSendQuery()) {
                // Send a question
                pHandler->SendQueryQuestion(L"What were the main action items?");
            } else {
                // Need to request privilege
                pHandler->RequestSendQueryPrivilege();
            }
        }
    }
    
    void onReceiveQueryAnswer(IMeetingAICompanionQueryItem* pQueryItem) override {
        // Received an answer to our question
        if (pQueryItem) {
            const zchar_t* queryId = pQueryItem->GetQueryID();
            // "Qustion" (sic): match the spelling in your SDK version's header
            const zchar_t* question = pQueryItem->GetQustionContent();
            const zchar_t* answer = pQueryItem->GetAnswerContent();
            time_t timestamp = pQueryItem->GetTimeStamp();
            
            MeetingAICompanionQueryRequestError errorCode = pQueryItem->GetErrorCode();
            if (errorCode == MeetingAICompanionQueryRequestError_OK) {
                // Display answer to user
                
                // Send feedback if user indicates quality
                // pQueryItem->Feedback(MeetingAICompanionQueryFeedbackType_Good);
                // or
                // pQueryItem->Feedback(MeetingAICompanionQueryFeedbackType_Bad);
            } else {
                // Handle error
                const zchar_t* errorMsg = pQueryItem->GetErrorMsg();
            }
        }
    }
    
    void onQuerySettingChanged(MeetingAICompanionQuerySettingOptions eSetting) override {
        // Query settings changed
        switch (eSetting) {
            case MeetingAICompanionQuerySettingOptions_WhenQueryStarted:
                // All can ask about discussions since AI started
                break;
            case MeetingAICompanionQuerySettingOptions_WhenParticipantsJoin:
                // Can ask about discussions since they joined
                break;
            case MeetingAICompanionQuerySettingOptions_OnlyHost:
                // Only host can ask questions
                break;
            default:
                // ... handle other settings
                break;
        }
    }
    
    void onFailedToStartQuery(bool bTimeout) override {
        if (bTimeout) {
            // Request timed out
        } else {
            // Request declined
        }
    }
    
    void onSendQueryPrivilegeChanged(bool canSendQuery) override {
        // Privilege to send queries changed
        if (canSendQuery) {
            // Can now send questions
        } else {
            // Lost ability to send questions
        }
    }
    
    void onFailedToRequestSendQuery(bool bTimeout) override {
        // Failed to get send query privilege
    }
    
    // ... other callbacks for request handling
    void onReceiveRequestToEnableQuery(
        IMeetingApproveEnableQueryHandler* pHandler) override {}
    void onReceiveRequestToStartQuery(
        IMeetingApproveStartQueryHandler* pHandler) override {}
    void onQueryEnableActionCallback(
        IMeetingEnableQueryActionHandler* pHandler) override {}
    void onReceiveRequestToSendQuery(
        IMeetingApproveSendQueryHandler* pHandler) override {}
};

// Register the handler (static so it outlives the registration)
static AIQueryEventHandler queryHandler;
queryHelper->SetEvent(&queryHandler);
```
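
When `CanSendQuery()` returns false, the question in the handler above is never sent. One way to avoid losing it is to queue questions until the privilege arrives. `QuestionQueue` is a hypothetical helper, and the sketch assumes `zchar_t` is `wchar_t` on Windows, matching the `L"..."` literal used above.

```cpp
#include <cassert>
#include <cstddef>
#include <deque>
#include <functional>
#include <string>
#include <utility>

// Hypothetical helper, not part of the Zoom SDK.
class QuestionQueue {
public:
    using SendFn = std::function<void(const std::wstring&)>;

    explicit QuestionQueue(SendFn send) : m_send(std::move(send)) {
        assert(m_send != nullptr);
    }

    // Sends right away if allowed; otherwise keeps the question for later.
    void Ask(std::wstring question) {
        m_pending.push_back(std::move(question));
        Flush();
    }

    // Feed this from CanSendQuery() and onSendQueryPrivilegeChanged().
    void SetCanSend(bool canSend) {
        m_canSend = canSend;
        Flush();
    }

    std::size_t PendingCount() const { return m_pending.size(); }

private:
    // Sends queued questions in the order they were asked.
    void Flush() {
        while (m_canSend && !m_pending.empty()) {
            std::wstring next = std::move(m_pending.front());
            m_pending.pop_front();
            m_send(next);
        }
    }

    SendFn m_send;
    std::deque<std::wstring> m_pending;
    bool m_canSend = false;
};
```

The send callback would wrap `pHandler->SendQueryQuestion(question.c_str())`, provided the `IMeetingSendQueryHandler*` is still valid at that point.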

### Change Query Settings (Host Only)

```cpp
bool canChange = false;
SDKError err = queryHelper->CanChangeQuerySetting(canChange);
if (err == SDKERR_SUCCESS && canChange) {
    // Set who can ask questions
    queryHelper->ChangeQuerySettings(
        MeetingAICompanionQuerySettingOptions_WhenParticipantsJoin);
    
    // Get current setting
    MeetingAICompanionQuerySettingOptions currentSetting = 
        queryHelper->GetSelectedQuerySetting();
}
```
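
The setting controls both who may ask and how far back a question can reach. This sketch models the three options described in `onQuerySettingChanged`, for example to show an "answers cover discussion since..." hint. All names are hypothetical.

```cpp
#include <cassert>
#include <ctime>

// Hypothetical mirror of three MeetingAICompanionQuerySettingOptions values.
enum class QueryScope { WhenQueryStarted, WhenParticipantsJoin, OnlyHost };

struct Asker {
    bool isHost;
    std::time_t joinedAt;
};

// Returns false if the user may not ask; otherwise writes the earliest
// discussion time their questions can cover into `from` when the option names one.
bool GetAskableFrom(QueryScope scope, const Asker& asker,
                    std::time_t queryStartedAt, std::time_t& from) {
    switch (scope) {
        case QueryScope::WhenQueryStarted:
            from = queryStartedAt;
            return true;
        case QueryScope::WhenParticipantsJoin:
            from = asker.joinedAt;
            return true;
        case QueryScope::OnlyHost:
            return asker.isHost;  // Leaves `from` unchanged.
    }
    return false;
}

void GetAskableFromExample() {
    // A participant cannot ask at all under the host-only option.
    std::time_t from = 0;
    assert(!GetAskableFrom(QueryScope::OnlyHost, {false, 200}, 100, from));
}
```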

### Legal Notices

```cpp
bool isAvailable = false;
queryHelper->IsAICompanionQueryLegalNoticeAvailable(isAvailable);
if (isAvailable) {
    const zchar_t* prompt = queryHelper->GetAICompanionQueryLegalNoticesPrompt();
    const zchar_t* explained = queryHelper->GetAICompanionQueryLegalNoticesExplained();
    // Display legal notice to user
}
```
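
The getters return raw pointers whose lifetime is not specified here, so copying them before handing them to a UI is the cautious choice. A minimal sketch follows, assuming `zchar_t` is `wchar_t` on Windows; `LegalNotice`, `CopySdkString`, and `BuildLegalNotice` are hypothetical names.

```cpp
#include <cassert>
#include <string>

// Hypothetical app-side copy of the two notice strings.
struct LegalNotice {
    std::wstring prompt;
    std::wstring explained;
};

// Constructing std::wstring from nullptr is undefined behavior, so map it to "".
std::wstring CopySdkString(const wchar_t* s) {
    return s ? std::wstring(s) : std::wstring();
}

// Returns true when there is a non-empty prompt to display.
bool BuildLegalNotice(bool isAvailable, const wchar_t* prompt,
                      const wchar_t* explained, LegalNotice& out) {
    if (!isAvailable) return false;
    out.prompt = CopySdkString(prompt);
    out.explained = CopySdkString(explained);
    return !out.prompt.empty();
}

void BuildLegalNoticeExample() {
    // Placeholder text stands in for the strings the SDK would return.
    LegalNotice notice;
    assert(BuildLegalNotice(true, L"prompt text", nullptr, notice));
    assert(notice.explained.empty());
}
```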

---

## 3. Controller-Level Operations

The main controller provides global AI Companion controls.

### Turn All AI Features On/Off

```cpp
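IMeetingAICompanionController* aiCtrl = meetingService->GetMeetingAICompanionController();
if (!aiCtrl) return;

// The off and on blocks below are alternatives: run only the one the user chose.
// Check support first, then permission.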
if (aiCtrl->IsTurnoffAllAICompanionsSupported()) {
    // Can turn off all AI features
    if (aiCtrl->CanTurnOffAllAICompanions()) {
        bool deleteAssets = false;  // false keeps meeting assets, true deletes them
        aiCtrl->TurnOffAllAICompanions(deleteAssets);
    }
}

if (aiCtrl->IsTurnOnAllAICompanionsSupported()) {
    // Can turn on all AI features
    if (aiCtrl->CanTurnOnAllAICompanions()) {
        aiCtrl->TurnOnAllAICompanions();
    }
}
```

### Request Host to Toggle AI Features

```cpp
// For non-host users: send only the request that matches the user's choice
if (aiCtrl->CanRequestTurnoffAllAICompanions()) {
    aiCtrl->RequestTurnoffAllAICompanions();
}

if (aiCtrl->CanRequestTurnOnAllAICompanions()) {
    aiCtrl->RequestTurnOnAllAICompanions();
}
```
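
The direct calls and the request calls can sit behind one entry point that prefers acting directly and falls back to asking the host. The controller method names come from the snippets above; `SetAllAICompanions`, `ToggleResult`, and `FakeController` are hypothetical, and return values of the SDK calls are ignored for brevity.

```cpp
#include <cassert>
#include <string>

// Hypothetical result type, not part of the Zoom SDK.
enum class ToggleResult { NotAllowed, Applied, Requested };

// Templated so it accepts either the real controller or a test double.
template <typename Controller>
ToggleResult SetAllAICompanions(Controller* ctrl, bool turnOn, bool deleteAssets) {
    if (!ctrl) return ToggleResult::NotAllowed;
    if (turnOn) {
        if (ctrl->IsTurnOnAllAICompanionsSupported() && ctrl->CanTurnOnAllAICompanions()) {
            ctrl->TurnOnAllAICompanions();
            return ToggleResult::Applied;
        }
        if (ctrl->CanRequestTurnOnAllAICompanions()) {
            ctrl->RequestTurnOnAllAICompanions();
            return ToggleResult::Requested;
        }
    } else {
        if (ctrl->IsTurnoffAllAICompanionsSupported() && ctrl->CanTurnOffAllAICompanions()) {
            ctrl->TurnOffAllAICompanions(deleteAssets);
            return ToggleResult::Applied;
        }
        if (ctrl->CanRequestTurnoffAllAICompanions()) {
            ctrl->RequestTurnoffAllAICompanions();
            return ToggleResult::Requested;
        }
    }
    return ToggleResult::NotAllowed;
}

// Hypothetical test double that records the last action taken.
struct FakeController {
    bool canToggle = false;
    bool canRequest = false;
    std::string lastCall;

    bool IsTurnOnAllAICompanionsSupported() { return true; }
    bool IsTurnoffAllAICompanionsSupported() { return true; }
    bool CanTurnOnAllAICompanions() { return canToggle; }
    bool CanTurnOffAllAICompanions() { return canToggle; }
    bool CanRequestTurnOnAllAICompanions() { return canRequest; }
    bool CanRequestTurnoffAllAICompanions() { return canRequest; }
    void TurnOnAllAICompanions() { lastCall = "on"; }
    void TurnOffAllAICompanions(bool) { lastCall = "off"; }
    void RequestTurnOnAllAICompanions() { lastCall = "request-on"; }
    void RequestTurnoffAllAICompanions() { lastCall = "request-off"; }
};

void SetAllAICompanionsExample() {
    FakeController participant;
    participant.canRequest = true;
    assert(SetAllAICompanions(&participant, false, false) == ToggleResult::Requested);
}
```

Branching on the `Can...` checks instead of a cached "is host" flag keeps the logic correct when roles change during the meeting.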

### Controller Event Handler

```cpp
class AICompanionCtrlEventHandler : public IMeetingAICompanionCtrlEvent {
public:
    void onAICompanionFeatureTurnOffByParticipant(
        IAICompanionFeatureTurnOnAgainHandler* handler) override 
    {
        // Participant turned off AI feature before host joined
        if (handler) {
            IList<AICompanionFeature>* features = handler->GetFeatureList();
            IList<AICompanionFeature>* deletedAssets = 
                handler->GetAssetsDeletedFeatureList();
            
            // Host can turn features back on
            handler->TurnOnAgain();
            // Or agree to keep them off
            // handler->AgreeTurnOff();
        }
    }
    
    void onAICompanionFeatureSwitchRequested(
        IAICompanionFeatureSwitchHandler* handler) override 
    {
        // User requested to toggle AI features
        if (handler) {
            unsigned int requesterId = handler->GetRequestUserID();
            bool isTurningOn = handler->IsTurnOn();
            
            bool deleteAssets = false;
            handler->Agree(deleteAssets);
            // or handler->Decline();
        }
    }
    
    void onAICompanionFeatureSwitchRequestResponse(
        bool bTimeout, bool bAgree, bool bTurnOn) override 
    {
        // Response to our request
        if (!bTimeout && bAgree) {
            // Request approved
        }
    }
    
    void onAICompanionFeatureCanNotBeTurnedOff(
        IList<AICompanionFeature>* features) override 
    {
        // These features cannot be turned off
        if (features) {
            for (int i = 0; i < features->GetCount(); i++) {
                AICompanionFeature feature = features->GetItem(i);
                // Handle each feature
            }
        }
    }
    
    void onHostUnsupportedStopNotesRequest() override {
        // Host's client doesn't support stopping Notes
    }
};

// Register controller event handler (static so it outlives the registration)
static AICompanionCtrlEventHandler ctrlHandler;
aiCtrl->SetEvent(&ctrlHandler);
```
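
`onAICompanionFeatureSwitchRequestResponse` above handles only the approved case. This sketch covers all three outcomes with a hypothetical `DescribeSwitchResponse` function.

```cpp
#include <cassert>
#include <string>

// Hypothetical helper that turns two of the callback's flags into a status message.
std::string DescribeSwitchResponse(bool bTimeout, bool bAgree) {
    const std::string request = "Request";
    if (bTimeout) return request + " timed out";
    return request + (bAgree ? " approved" : " declined");
}

void DescribeSwitchResponseExample() {
    assert(DescribeSwitchResponse(false, false) == "Request declined");
}
```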

---

## Complete Example: Smart Summary Flow

```cpp
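#include <windows.h>
#include <cstdint>
#include <meeting_service_interface.h>

using namespace ZOOM_SDK_NAMESPACE;

class SmartSummaryManager {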
private:
    IMeetingAICompanionController* m_aiCtrl = nullptr;
    IMeetingAICompanionSmartSummaryHelper* m_summaryHelper = nullptr;
    
    class SummaryHandler : public IMeetingAICompanionSmartSummaryHelperEvent {
    public:
        SmartSummaryManager* m_manager = nullptr;
        
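        void onSmartSummaryStateNotSupported() override {
            m_manager->m_stopHandler = nullptr;  // Not running: drop any saved stop handler
            m_manager->OnFeatureNotSupported();
        }
        
        void onSmartSummaryStateSupportedButDisabled(
            IMeetingEnableSmartSummaryHandler* handler) override {
            m_manager->m_stopHandler = nullptr;  // Not running: drop any saved stop handler
            if (handler && !handler->IsForRequest()) {
                handler->EnableSmartSummary();
            }
        }
        
        void onSmartSummaryStateEnabledButNotStarted(
            IMeetingStartSmartSummaryHandler* handler) override {
            m_manager->m_stopHandler = nullptr;  // Not running: drop any saved stop handler
            if (handler && !handler->IsForRequest()) {
                handler->StartSmartSummary();
            }
        }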
        
        void onSmartSummaryStateStarted(
            IMeetingStopSmartSummaryHandler* handler) override {
            m_manager->OnSummaryStarted(handler);
        }
        
        void onFailedToStartSmartSummary(bool bTimeout) override {
            m_manager->OnStartFailed(bTimeout);
        }
        
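        // The next three callbacks approve or confirm automatically for brevity;
        // a production app should ask the user first.
        void onSmartSummaryEnableRequestReceived(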
            IMeetingApproveEnableSmartSummaryHandler* handler) override {
            if (handler) handler->ContinueApprove();
        }
        
        void onSmartSummaryStartRequestReceived(
            IMeetingApproveStartSmartSummaryHandler* handler) override {
            if (handler) handler->Approve();
        }
        
        void onSmartSummaryEnableActionCallback(
            IMeetingEnableSmartSummaryActionHandler* handler) override {
            if (handler) handler->Confirm();
        }
    };
    
    SummaryHandler m_handler;
    IMeetingStopSmartSummaryHandler* m_stopHandler = nullptr;
    
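public:
    SmartSummaryManager() = default;
    
    // Non-copyable: the SDK holds &m_handler, and m_handler points back at this object
    SmartSummaryManager(const SmartSummaryManager&) = delete;
    SmartSummaryManager& operator=(const SmartSummaryManager&) = delete;
    
    bool Initialize(IMeetingService* meetingService) {
        if (!meetingService) return false;
        
        m_aiCtrl = meetingService->GetMeetingAICompanionController();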
        if (!m_aiCtrl) return false;
        
        m_summaryHelper = m_aiCtrl->GetMeetingAICompanionSmartSummaryHelper();
        if (!m_summaryHelper) return false;
        
        m_handler.m_manager = this;
        m_summaryHelper->SetEvent(&m_handler);
        return true;
    }
    
    void OnFeatureNotSupported() {
        // Update UI - feature not available
    }
    
    void OnSummaryStarted(IMeetingStopSmartSummaryHandler* handler) {
        m_stopHandler = handler;  // nullptr if the current user can't stop the summary
        // Update UI - summary is running
    }
    
    void OnStartFailed(bool timeout) {
        // Show error message
    }
    
    void StopSummary() {
        if (m_stopHandler) {
            m_stopHandler->StopSmartSummary();
            m_stopHandler = nullptr;
        }
    }
};
```

---

## AI Companion Features Summary

| Feature (`AICompanionFeature`) | Description | Assets Generated |
|---------|-------------|------------------|
| `SMART_SUMMARY` | AI meeting summary | Summary document |
| `QUERY` | AI Q&A about meeting | Transcript |
| `SMART_RECORDING` | AI-enhanced recording | Recording with AI insights |
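
The table is useful when warning a host before passing `deleteAssets = true`. This sketch lists the assets the table gives for each active feature; `Feature`, `AssetName`, and `BuildDeleteWarning` are hypothetical app-side names.

```cpp
#include <cassert>
#include <cstddef>
#include <string>
#include <vector>

// Hypothetical mirror of the three features in the table.
enum class Feature { SmartSummary, Query, SmartRecording };

const char* AssetName(Feature feature) {
    switch (feature) {
        case Feature::SmartSummary:   return "Summary document";
        case Feature::Query:          return "Transcript";
        case Feature::SmartRecording: return "Recording with AI insights";
    }
    return "Unknown asset";
}

// Returns an empty string when no features are active, so no dialog is needed.
std::string BuildDeleteWarning(const std::vector<Feature>& activeFeatures) {
    if (activeFeatures.empty()) return "";
    std::string text = "Active features generate: ";
    for (std::size_t i = 0; i < activeFeatures.size(); i++) {
        if (i > 0) text += ", ";
        text += AssetName(activeFeatures[i]);
    }
    return text;
}

void BuildDeleteWarningExample() {
    assert(BuildDeleteWarning({Feature::Query}) == "Active features generate: Transcript");
}
```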

---

## Related Documentation

- [Singleton Hierarchy](../concepts/singleton-hierarchy.md) - Complete navigation map
- [SDK Architecture Pattern](../concepts/sdk-architecture-pattern.md) - Universal 3-step pattern
- [Captions & Transcription](captions-transcription.md) - Related live transcription features
