# Authentication Flow Pattern

Complete guide to authenticating with the Zoom Windows SDK using JWT tokens.

---

## Overview

After `InitSDK`, authentication is the first required step before joining or starting a meeting. Meeting SDK apps authenticate with a JWT (JSON Web Token), and the result arrives asynchronously through a callback.

### Flow Sequence

```
1. Initialize SDK (InitSDK)
2. [OPTIONAL] Register Network Connection Handler for proxy detection
   2a. Wait for onProxyDetectComplete() callback
3. Create Auth Service (CreateAuthService)
4. Set Event Listener (SetEvent)
5. Call SDKAuth with JWT token
6. Process Windows messages (CRITICAL!)
7. Wait for onAuthenticationReturn callback
8. Create Meeting Service (CreateMeetingService)
9. Join/Start meeting
10. Wait for MEETING_STATUS_INMEETING callback
11. NOW safe to use controllers (GetMeetingAudioController, etc.)
```
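
Steps 6 and 7 depend on each other: a queued callback cannot run until something drains the queue. This is a minimal, SDK-free sketch of that dependency, assuming callbacks are delivered through the waiting thread's message queue. `FakeMessageQueue`, `WaitUntil`, and `SimulateAuth` are hypothetical names, not SDK APIs.

```cpp
#include <chrono>
#include <functional>
#include <queue>
#include <thread>
#include <utility>

// Hypothetical stand-in for the thread's Windows message queue.
class FakeMessageQueue {
public:
    void Post(std::function<void()> callback) { pending_.push(std::move(callback)); }

    // Plays the role of the PeekMessage/DispatchMessage loop: runs everything queued.
    void Pump() {
        while (!pending_.empty()) {
            auto callback = std::move(pending_.front());
            pending_.pop();
            callback();
        }
    }

private:
    std::queue<std::function<void()>> pending_;
};

// Hypothetical helper: pump, check the condition, and give up at the deadline.
bool WaitUntil(const std::function<bool()>& done,
               const std::function<void()>& pump,
               std::chrono::milliseconds timeout) {
    const auto deadline = std::chrono::steady_clock::now() + timeout;
    for (;;) {
        pump();
        if (done()) return true;
        if (std::chrono::steady_clock::now() >= deadline) return false;
        std::this_thread::sleep_for(std::chrono::milliseconds(10));
    }
}

// Queues a fake success callback, then waits with or without pumping.
bool SimulateAuth(bool pumpMessages) {
    FakeMessageQueue queue;
    bool authenticated = false;
    queue.Post([&] { authenticated = true; });  // Stands in for onAuthenticationReturn

    return WaitUntil([&] { return authenticated; },
                     [&] { if (pumpMessages) queue.Pump(); },
                     std::chrono::milliseconds(50));
}
```

`SimulateAuth(true)` succeeds, while `SimulateAuth(false)` times out even though the result was already queued.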

### State Machine

```
┌──────────────────┐
│  UNINITIALIZED   │
└────────┬─────────┘
         │ InitSDK()
         ▼
┌──────────────────┐
│   INITIALIZED    │
└────────┬─────────┘
         │ CreateAuthService() + SDKAuth()
         ▼
┌──────────────────┐
│  AUTHENTICATING  │
└────────┬─────────┘
         │ onAuthenticationReturn (AUTHRET_SUCCESS)
         ▼
┌──────────────────┐
│  MEETING READY   │
└────────┬─────────┘
         │ Join() or Start()
         ▼
┌──────────────────┐
│     JOINING      │
└────────┬─────────┘
         │ onMeetingStatusChanged (MEETING_STATUS_INMEETING)
         ▼
┌──────────────────┐
│    IN MEETING    │
│ (Controllers OK) │
└──────────────────┘
```
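
One way to enforce this ordering in your own code is to track the state explicitly and reject out-of-order events. This is a sketch only: `SdkState`, `SdkEvent`, and `TryTransition` are hypothetical app-side names.

```cpp
// Hypothetical app-side mirror of the state machine (not SDK types).
enum class SdkState {
    Uninitialized, Initialized, Authenticating, MeetingReady, Joining, InMeeting
};

enum class SdkEvent {
    InitSucceeded,    // InitSDK() returned SDKERR_SUCCESS
    AuthRequested,    // SDKAuth() returned SDKERR_SUCCESS
    AuthSucceeded,    // onAuthenticationReturn(AUTHRET_SUCCESS)
    JoinRequested,    // Join() or Start() returned SDKERR_SUCCESS
    StatusInMeeting   // onMeetingStatusChanged(MEETING_STATUS_INMEETING)
};

// Applies the event if it is legal in the current state.
// Returns false and leaves the state unchanged otherwise.
bool TryTransition(SdkState& state, SdkEvent event) {
    struct Edge { SdkState from; SdkEvent on; SdkState to; };
    static const Edge kEdges[] = {
        {SdkState::Uninitialized,  SdkEvent::InitSucceeded,   SdkState::Initialized},
        {SdkState::Initialized,    SdkEvent::AuthRequested,   SdkState::Authenticating},
        {SdkState::Authenticating, SdkEvent::AuthSucceeded,   SdkState::MeetingReady},
        {SdkState::MeetingReady,   SdkEvent::JoinRequested,   SdkState::Joining},
        {SdkState::Joining,        SdkEvent::StatusInMeeting, SdkState::InMeeting},
    };

    for (const Edge& edge : kEdges) {
        if (edge.from == state && edge.on == event) {
            state = edge.to;
            return true;
        }
    }
    return false;
}
```

A `false` return flags a sequencing bug, such as trying to join before authentication has completed.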

---

## Complete Working Example

```cpp
#include <windows.h>
#include <cstdint>
#include <zoom_sdk.h>
#include <auth_service_interface.h>
#include <iostream>
#include <string>
#include <chrono>
#include <thread>

using namespace ZOOM_SDK_NAMESPACE;

// Global state
bool g_authenticated = false;
bool g_exit = false;
IAuthService* g_authService = nullptr;

// Step 1: Create Event Listener
class MyAuthListener : public IAuthServiceEvent {
public:
    void onAuthenticationReturn(AuthResult ret) override {
        std::cout << "[AUTH] Callback received! Result: " << ret << std::endl;
        
        switch (ret) {
        case AUTHRET_SUCCESS:
            std::cout << "[AUTH] Authentication successful!" << std::endl;
            g_authenticated = true;
            break;
        case AUTHRET_KEYORSECRETEMPTY:
            std::cerr << "[AUTH] ERROR: SDK Key or Secret is empty" << std::endl;
            break;
        case AUTHRET_JWTTOKENWRONG:
            std::cerr << "[AUTH] ERROR: JWT token is invalid" << std::endl;
            break;
        case AUTHRET_OVERTIME:
            std::cerr << "[AUTH] ERROR: Authentication timeout" << std::endl;
            break;
        case AUTHRET_NETWORKISSUE:
            std::cerr << "[AUTH] ERROR: Network connection issue" << std::endl;
            break;
        default:
            std::cerr << "[AUTH] ERROR: Unknown error: " << ret << std::endl;
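        }
        
        // On failure, stop the wait loop instead of running until the timeout
        if (ret != AUTHRET_SUCCESS) {
            g_exit = true;
        }
    }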
    
    void onLoginReturnWithReason(LOGINSTATUS ret, IAccountInfo* info, LoginFailReason reason) override {
        // Not used for JWT auth
    }
    
    void onLogout() override {
        std::cout << "[AUTH] Logged out" << std::endl;
    }
    
    void onZoomIdentityExpired() override {
        std::cout << "[AUTH] Zoom identity expired" << std::endl;
    }
    
    void onZoomAuthIdentityExpired() override {
        std::cout << "[AUTH] Zoom auth identity expired" << std::endl;
    }
    
    #if defined(WIN32)
    void onNotificationServiceStatus(SDKNotificationServiceStatus status, 
                                     SDKNotificationServiceError error) override {
        std::cout << "[AUTH] Notification service status: " << status << std::endl;
    }
    #endif
};

// Step 2: Initialize SDK
bool InitializeSDK() {
    std::cout << "[1/3] Initializing SDK..." << std::endl;
    
    InitParam initParam;
    initParam.strWebDomain = L"https://zoom.us";
    initParam.strSupportUrl = L"https://zoom.us";
    initParam.emLanguageID = LANGUAGE_English;
    initParam.enableLogByDefault = true;
    initParam.enableGenerateDump = true;
    
    SDKError err = InitSDK(initParam);
    if (err != SDKERR_SUCCESS) {
        std::cerr << "ERROR: InitSDK failed: " << err << std::endl;
        return false;
    }
    
    std::cout << "SDK initialized successfully" << std::endl;
    return true;
}

// Step 3: Authenticate
bool AuthenticateSDK(const std::wstring& jwt_token) {
    std::cout << "[2/3] Authenticating..." << std::endl;
    
    // Create auth service
    SDKError err = CreateAuthService(&g_authService);
    if (err != SDKERR_SUCCESS || !g_authService) {
        std::cerr << "ERROR: CreateAuthService failed: " << err << std::endl;
        return false;
    }
    std::cout << "Auth service created" << std::endl;
    
    // Set event listener
    err = g_authService->SetEvent(new MyAuthListener());
    if (err != SDKERR_SUCCESS) {
        std::cerr << "ERROR: SetEvent failed: " << err << std::endl;
        return false;
    }
    std::cout << "Event listener set" << std::endl;
    
    // Validate JWT token
    if (jwt_token.empty()) {
        std::cerr << "ERROR: JWT token is empty!" << std::endl;
        return false;
    }
    std::cout << "JWT token length: " << jwt_token.length() << " characters" << std::endl;
    
    // Create auth context
    AuthContext authContext;
    authContext.jwt_token = jwt_token.c_str();
    
    // Call SDKAuth
    err = g_authService->SDKAuth(authContext);
    if (err != SDKERR_SUCCESS) {
        std::cerr << "ERROR: SDKAuth failed: " << err << std::endl;
        return false;
    }
    
    std::cout << "SDKAuth called successfully, waiting for callback..." << std::endl;
    return true;
}

// Step 4: Wait for Authentication (WITH MESSAGE LOOP!)
bool WaitForAuthentication(int timeoutSeconds = 30) {
    std::cout << "[3/3] Waiting for authentication..." << std::endl;
    
    auto startTime = std::chrono::steady_clock::now();
    
    while (!g_authenticated && !g_exit) {
        // CRITICAL: Process Windows messages for SDK callbacks!
        MSG msg;
        while (PeekMessage(&msg, NULL, 0, 0, PM_REMOVE)) {
            TranslateMessage(&msg);
            DispatchMessage(&msg);
        }
        
        // Check timeout
        auto elapsed = std::chrono::duration_cast<std::chrono::seconds>(
            std::chrono::steady_clock::now() - startTime).count();
        
        if (elapsed >= timeoutSeconds) {
            std::cerr << "ERROR: Authentication timeout after " << timeoutSeconds << " seconds" << std::endl;
            return false;
        }
        
        // Small sleep to avoid CPU spinning
        std::this_thread::sleep_for(std::chrono::milliseconds(100));
    }
    
    return g_authenticated;
}

// Main function
int main() {
    // Your JWT token here
    std::wstring jwt_token = L"eyJhbGciOiJIUzI1NiIsInR5cCI6IkpXVCJ9...";
    
    // Step 1: Initialize SDK
    if (!InitializeSDK()) {
        return 1;
    }
    
    // Step 2: Authenticate
    if (!AuthenticateSDK(jwt_token)) {
        return 1;
    }
    
    // Step 3: Wait for callback
    if (!WaitForAuthentication()) {
        return 1;
    }
    
    std::cout << "\n✓ Authentication complete! Ready to join meeting." << std::endl;
    
    // Now you can join meetings...
    
    // Cleanup
    if (g_authService) {
        DestroyAuthService(g_authService);
    }
    CleanUPSDK();
    
    return 0;
}
```

---

## Optional: Network/Proxy Detection

If your app needs to work behind corporate proxies, register the network connection handler **after InitSDK** but **before authentication**:

```cpp
#include <network_connection_handler_interface.h>

bool g_proxyDetected = false;

class MyNetworkHandler : public INetworkConnectionHandler {
public:
    void onProxyDetectComplete() override {
        std::cout << "[NETWORK] Proxy detection complete" << std::endl;
        // NOW safe to proceed with authentication
        g_proxyDetected = true;
    }
    
    void onProxySettingNotification(IProxySettingHandler* handler) override {
        // Handle proxy settings if needed
        std::cout << "[NETWORK] Proxy settings notification" << std::endl;
    }
    
    void onSSLCertVerifyNotification(ISSLCertVerificationHandler* handler) override {
        // Handle SSL cert verification if needed
        std::cout << "[NETWORK] SSL cert verification" << std::endl;
    }
};

bool WaitForProxyDetection() {
    // Create network helper
    INetworkConnectionHelper* networkHelper = nullptr;
    CreateNetworkConnectionHelper(&networkHelper);
    
    if (networkHelper) {
        networkHelper->RegisterNetworkConnectionHandler(new MyNetworkHandler());
        
        // Wait for onProxyDetectComplete callback
        while (!g_proxyDetected) {
            MSG msg;
            while (PeekMessage(&msg, NULL, 0, 0, PM_REMOVE)) {
                TranslateMessage(&msg);
                DispatchMessage(&msg);
            }
            std::this_thread::sleep_for(std::chrono::milliseconds(100));
        }
        
        return true;
    }
    return false;
}
```

> **When to use**: Only needed if you're behind a corporate proxy or need SSL certificate handling. Most apps can skip this step.

---

## JWT Token Setup

### Generating a JWT Token

1. **Go to Zoom Marketplace**: https://marketplace.zoom.us/
2. **Create/Select App**: Go to "Develop" → "Build App" → "Meeting SDK"
3. **Get Credentials**: Open the "App Credentials" tab and copy:
   - SDK Key (Client ID)
   - SDK Secret (Client Secret)
4. **Generate JWT**: Use the built-in JWT generator, or create one manually by signing it with the SDK Secret
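
Creating a token manually means Base64URL-encoding a header and a payload, then signing both. A minimal sketch follows. The HS256 header and the `appKey` claim match the sample token in this guide; the `iat`, `exp`, and `tokenExp` claims are assumptions to verify against Zoom's current documentation. `BuildJwt` and `HmacSha256` are hypothetical names, and the signer is left abstract because the C++ standard library has no HMAC.

```cpp
#include <cstdint>
#include <functional>
#include <string>

// Base64URL without padding, as JWTs require.
std::string Base64UrlEncode(const std::string& in) {
    static const char kAlphabet[] =
        "ABCDEFGHIJKLMNOPQRSTUVWXYZabcdefghijklmnopqrstuvwxyz0123456789-_";
    std::string out;
    std::uint32_t buffer = 0;
    int bits = 0;  // Number of unread bits at the low end of buffer
    for (unsigned char c : in) {
        buffer = (buffer << 8) | c;
        bits += 8;
        while (bits >= 6) {
            bits -= 6;
            out += kAlphabet[(buffer >> bits) & 0x3F];
        }
    }
    if (bits > 0) {
        out += kAlphabet[(buffer << (6 - bits)) & 0x3F];  // Zero-fill the last group
    }
    return out;
}

// Hypothetical signer: must return the raw HMAC-SHA256 bytes of the message,
// keyed with the SDK Secret. Supply it from a vetted crypto library.
using HmacSha256 = std::function<std::string(const std::string& message)>;

// Assumes sdkKey contains no characters that need JSON escaping.
std::string BuildJwt(const std::string& sdkKey, long long issuedAt,
                     long long lifetimeSeconds, const HmacSha256& sign) {
    const std::string header = R"({"alg":"HS256","typ":"JWT"})";
    const std::string expiry = std::to_string(issuedAt + lifetimeSeconds);

    // Assumption: iat, exp, and tokenExp (Unix seconds) are the expected time claims.
    const std::string payload =
        "{\"appKey\":\"" + sdkKey + "\",\"iat\":" + std::to_string(issuedAt) +
        ",\"exp\":" + expiry + ",\"tokenExp\":" + expiry + "}";

    const std::string signingInput = Base64UrlEncode(header) + "." + Base64UrlEncode(payload);
    return signingInput + "." + Base64UrlEncode(sign(signingInput));
}
```

Anyone who holds the SDK Secret can sign tokens for your app, so prefer running this step on a server and shipping only the finished token to the client.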

### JWT Token Format

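A well-formed token has these properties:
- **Length**: typically 200-500 characters
- **Starts with**: `eyJ` (the Base64URL-encoded start of the JSON header)
- **Contains**: Two periods (`.`) separating three parts: header, payload, and signature
- **Example**: `eyJhbGciOiJIUzI1NiIsInR5cCI6IkpXVCJ9.eyJhcHBLZXk...`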
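
The middle part is encoded, not encrypted, so you can inspect it locally, for example to catch an expired token before calling `SDKAuth`. This sketch assumes the payload carries the standard `exp` claim in Unix seconds, written as `"exp":` with no space before the colon. `ReadExpiry` is a hypothetical helper and does not verify the signature.

```cpp
#include <cstdint>
#include <cstdlib>
#include <string>

// Decodes unpadded Base64URL; returns false on any character outside the alphabet.
bool Base64UrlDecode(const std::string& in, std::string& out) {
    static const std::string kAlphabet =
        "ABCDEFGHIJKLMNOPQRSTUVWXYZabcdefghijklmnopqrstuvwxyz0123456789-_";
    out.clear();
    std::uint32_t buffer = 0;
    int bits = 0;
    for (char c : in) {
        const std::size_t value = kAlphabet.find(c);
        if (value == std::string::npos) return false;
        buffer = (buffer << 6) | static_cast<std::uint32_t>(value);
        bits += 6;
        if (bits >= 8) {
            bits -= 8;
            out += static_cast<char>((buffer >> bits) & 0xFF);
        }
    }
    return true;
}

// Hypothetical helper: extracts the exp claim from header.payload.signature.
// Assumption: a plain substring search is enough; use a JSON parser in production.
bool ReadExpiry(const std::string& jwt, long long& exp) {
    const std::size_t first = jwt.find('.');
    if (first == std::string::npos) return false;
    const std::size_t second = jwt.find('.', first + 1);
    if (second == std::string::npos) return false;

    std::string payload;
    if (!Base64UrlDecode(jwt.substr(first + 1, second - first - 1), payload)) return false;

    const std::string key = "\"exp\":";
    const std::size_t pos = payload.find(key);
    if (pos == std::string::npos) return false;

    const char* start = payload.c_str() + pos + key.size();
    char* end = nullptr;
    exp = std::strtoll(start, &end, 10);
    return end != start;  // False if no digits followed the key
}
```

Compare the result with `std::time(nullptr)`: if `exp` is in the past, fetch a fresh token instead of authenticating.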

### Loading from Configuration File

```cpp
#include <json/json.h>  // JsonCpp
#include <fstream>
#include <iostream>
#include <string>

bool LoadJWTFromConfig(std::wstring& jwt_token) {
    std::ifstream f("config.json");
    if (!f.is_open()) {
        std::cerr << "ERROR: config.json not found" << std::endl;
        return false;
    }
    
    Json::Value config;
    try {
        f >> config;
    } catch (const std::exception& e) {
        std::cerr << "ERROR: Failed to parse config.json: " << e.what() << std::endl;
        return false;
    }
    
    if (config["sdk_jwt"].empty()) {
        std::cerr << "ERROR: sdk_jwt not found in config.json" << std::endl;
        return false;
    }
    
    std::string jwt_str = config["sdk_jwt"].asString();
    jwt_token = std::wstring(jwt_str.begin(), jwt_str.end());
    
    return true;
}
```

**config.json**:
```json
{
  "sdk_jwt": "eyJhbGciOiJIUzI1NiIsInR5cCI6IkpXVCJ9...",
  "meeting_number": "1234567890",
  "passcode": "meeting_password"
}
```
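
The other two fields are JSON strings, but joining a meeting takes a 64-bit meeting number and a wide-character passcode. A minimal conversion sketch, using the hypothetical helpers `ParseMeetingNumber` and `WidenAscii`; tolerating spaces and hyphens in the number is an assumption about how users paste it.

```cpp
#include <cstdint>
#include <string>

// Hypothetical helper: converts a string such as "123 456 7890" to a number.
// Rejects empty input and any character other than digits, spaces, and hyphens.
bool ParseMeetingNumber(const std::string& text, std::uint64_t& number) {
    std::uint64_t value = 0;
    int digits = 0;
    for (char c : text) {
        if (c == ' ' || c == '-') continue;  // Assumption: separators are cosmetic
        if (c < '0' || c > '9') return false;
        if (++digits > 19) return false;     // 19 digits always fit in 64 bits
        value = value * 10 + static_cast<std::uint64_t>(c - '0');
    }
    if (digits == 0) return false;
    number = value;
    return true;
}

// Hypothetical helper: widens ASCII text and refuses multi-byte UTF-8,
// which byte-by-byte copying would corrupt.
bool WidenAscii(const std::string& text, std::wstring& wide) {
    for (unsigned char c : text) {
        if (c > 0x7F) return false;
    }
    wide.assign(text.begin(), text.end());
    return true;
}
```

For non-ASCII values such as display names, use `MultiByteToWideChar` with `CP_UTF8` instead.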

---

## Common Authentication Errors

### AuthResult Error Codes

| Code | Enum | Meaning | Solution |
|------|------|---------|----------|
| 0 | `AUTHRET_SUCCESS` | ✓ Success | Continue to join meeting |
| 1 | `AUTHRET_KEYORSECRETEMPTY` | SDK Key/Secret empty | Check JWT token |
| 3 | `AUTHRET_JWTTOKENWRONG` | Invalid JWT | Regenerate token |
| 4 | `AUTHRET_OVERTIME` | Request timeout | Check network |
| 5 | `AUTHRET_NETWORKISSUE` | Network problem | Check firewall/internet |
| 7 | `AUTHRET_CLIENT_INCOMPATIBLE` | SDK version mismatch | Update SDK |
| 10 | `AUTHRET_JWTTOKENEXPIRED` | JWT expired | Generate fresh token |

### Timeout (No Callback)

**Symptom**: Waiting forever, no callback received

**Causes**:
1. **Missing Windows message loop** (most common!)
2. Network/firewall blocking
3. Invalid JWT format

**Debug**:
```cpp
void onAuthenticationReturn(AuthResult ret) override {
    std::cout << "CALLBACK FIRED! Result: " << ret << std::endl;  // Does this print?
}
```

If you never see "CALLBACK FIRED!", you're not processing Windows messages!

### Invalid JWT Token

**Symptom**: `AUTHRET_JWTTOKENWRONG` (code 3)

**Causes**:
1. Token expired (typically 24-48 hours)
2. Wrong SDK Key/Secret used to generate token
3. Token generated for different app
4. Malformed token

**Solution**:
- Generate fresh JWT token from Zoom Marketplace
- Verify SDK credentials match
- Check token format (starts with "eyJ", has two dots)

### Network Issues

**Symptom**: `AUTHRET_NETWORKISSUE` (code 5) or timeout

**Solutions**:
- Check the internet connection
- Verify that you can reach zoom.us from a browser
- Check Windows Firewall settings
- Behind a corporate proxy, configure the proxy (see "Optional: Network/Proxy Detection")
- Temporarily disable antivirus to rule it out, then re-enable it

---

## Best Practices

### 1. Validate JWT Before Using

```cpp
bool ValidateJWT(const std::wstring& jwt_token) {
    // Check length
    if (jwt_token.length() < 100) {
        std::cerr << "JWT token too short: " << jwt_token.length() << std::endl;
        return false;
    }
    
    // Check starts with "eyJ"
    if (jwt_token.substr(0, 3) != L"eyJ") {
        std::cerr << "JWT token doesn't start with 'eyJ'" << std::endl;
        return false;
    }
    
    // Check has two dots (three parts)
    int dotCount = 0;
    for (wchar_t c : jwt_token) {
        if (c == L'.') dotCount++;
    }
    if (dotCount != 2) {
        std::cerr << "JWT token should have 2 dots, found: " << dotCount << std::endl;
        return false;
    }
    
    return true;
}
```

### 2. Add Timeout with Progress Updates

```cpp
bool WaitForAuthenticationWithProgress(int timeoutSeconds = 30) {
    auto startTime = std::chrono::steady_clock::now();
    int lastProgressSeconds = 0;
    
    while (!g_authenticated && !g_exit) {
        // Process messages
        MSG msg;
        while (PeekMessage(&msg, NULL, 0, 0, PM_REMOVE)) {
            TranslateMessage(&msg);
            DispatchMessage(&msg);
        }
        
        // Show progress every 5 seconds
        auto elapsed = std::chrono::duration_cast<std::chrono::seconds>(
            std::chrono::steady_clock::now() - startTime).count();
        
        if (elapsed > lastProgressSeconds && elapsed % 5 == 0) {
            std::cout << "Still waiting... (" << elapsed << "s)" << std::endl;
            lastProgressSeconds = elapsed;
        }
        
        if (elapsed >= timeoutSeconds) {
            return false;
        }
        
        std::this_thread::sleep_for(std::chrono::milliseconds(100));
    }
    
    return g_authenticated;
}
```

### 3. Cleanup on Failure

```cpp
void Cleanup() {
    if (g_authService) {
        DestroyAuthService(g_authService);
        g_authService = nullptr;
    }
    CleanUPSDK();
}

int main() {
    std::wstring jwt_token;
    if (!LoadJWTFromConfig(jwt_token)) {
        return 1;
    }
    
    if (!InitializeSDK()) {
        return 1;
    }
    
    if (!AuthenticateSDK(jwt_token)) {
        Cleanup();  // Always cleanup on failure
        return 1;
    }
    
    if (!WaitForAuthentication()) {
        Cleanup();
        return 1;
    }
    
    // ... use SDK ...
    
    Cleanup();  // Cleanup on success too
    return 0;
}
```
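
Repeating `Cleanup()` before every `return` is easy to get wrong as the function grows. An RAII scope guard is one alternative. In this sketch, `ScopeExit` and `RunSession` are hypothetical names, and the SDK steps are passed in as functions so the pattern stands on its own.

```cpp
#include <functional>
#include <utility>

// Hypothetical guard: runs the stored action when it goes out of scope.
class ScopeExit {
public:
    explicit ScopeExit(std::function<void()> action) : action_(std::move(action)) {}
    ~ScopeExit() { action_(); }  // Assumption: the action does not throw

    ScopeExit(const ScopeExit&) = delete;
    ScopeExit& operator=(const ScopeExit&) = delete;

private:
    std::function<void()> action_;
};

// Returns a process exit code: 0 on success, 1 on failure.
int RunSession(const std::function<bool()>& initialize,
               const std::function<bool()>& authenticate,
               const std::function<bool()>& waitForAuth,
               const std::function<void()>& cleanup) {
    if (!initialize()) return 1;  // Nothing to clean up yet

    ScopeExit guard(cleanup);     // From here on, every return path cleans up
    if (!authenticate()) return 1;
    if (!waitForAuth()) return 1;

    // ... use SDK ...
    return 0;
}
```

The guard is created only after initialization succeeds, so cleanup never runs against an SDK that failed to start.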

---

## After Authentication: Join/Start Meeting

Once authenticated, create the meeting service and join:

```cpp
#include <meeting_service_interface.h>

IMeetingService* g_meetingService = nullptr;
bool g_inMeeting = false;

void SetupControllers();  // Forward declaration: called by the listener

class MyMeetingListener : public IMeetingServiceEvent {
public:
    void onMeetingStatusChanged(MeetingStatus status, int iResult) override {
        std::cout << "[MEETING] Status changed: " << status << std::endl;
        
        switch (status) {
        case MEETING_STATUS_IDLE:
            std::cout << "[MEETING] Idle" << std::endl;
            break;
        case MEETING_STATUS_CONNECTING:
            std::cout << "[MEETING] Connecting..." << std::endl;
            break;
        case MEETING_STATUS_WAITINGFORHOST:
            std::cout << "[MEETING] Waiting for host..." << std::endl;
            break;
        case MEETING_STATUS_INMEETING:
            std::cout << "[MEETING] IN MEETING - Controllers now available!" << std::endl;
            g_inMeeting = true;
            SetupControllers();  // NOW safe to get controllers
            break;
        case MEETING_STATUS_DISCONNECTING:
            std::cout << "[MEETING] Disconnecting..." << std::endl;
            break;
        case MEETING_STATUS_ENDED:
            std::cout << "[MEETING] Ended" << std::endl;
            g_inMeeting = false;
            break;
        case MEETING_STATUS_FAILED:
            std::cerr << "[MEETING] FAILED - Error: " << iResult << std::endl;
            g_inMeeting = false;
            break;
        default:
            break;  // Other statuses need no handling here
        }
    }
    
    void onMeetingStatisticsWarningNotification(StatisticsWarningType type) override {}
    void onMeetingParameterNotification(const MeetingParameter* param) override {}
    void onSuspendParticipantsActivities() override {}
    void onAICompanionActiveChangeNotice(bool active) override {}
    void onMeetingTopicChanged(const zchar_t* topic) override {}
    void onMeetingFullToWatchLiveStream(const zchar_t* url) override {}
    void onUserNetworkStatusChanged(MeetingComponentType type, ConnectionQuality quality, 
                                     unsigned int userId, bool uplink) override {}
#if defined(WIN32)
    void onAppSignalPanelUpdated(IMeetingAppSignalHandler* handler) override {}
#endif
};

bool CreateAndJoinMeeting(UINT64 meetingNumber, const wchar_t* passcode, const wchar_t* userName) {
    // Step 1: Create meeting service
    SDKError err = CreateMeetingService(&g_meetingService);
    if (err != SDKERR_SUCCESS || !g_meetingService) {
        std::cerr << "ERROR: CreateMeetingService failed: " << err << std::endl;
        return false;
    }
    
    // Step 2: Set event listener
    g_meetingService->SetEvent(new MyMeetingListener());
    
    // Step 3: Prepare join parameters
    JoinParam joinParam;
    joinParam.userType = SDK_UT_WITHOUT_LOGIN;
    
    JoinParam4WithoutLogin& param = joinParam.param.withoutloginuserJoin;
    param.meetingNumber = meetingNumber;
    param.userName = userName;
    param.psw = passcode;
    param.isVideoOff = true;   // A bot typically joins with video off
    param.isAudioOff = false;  // Keep audio on to receive meeting audio
    
    // Step 4: Join!
    err = g_meetingService->Join(joinParam);
    if (err != SDKERR_SUCCESS) {
        std::cerr << "ERROR: Join failed: " << err << std::endl;
        return false;
    }
    
    std::cout << "Join() called, waiting for MEETING_STATUS_INMEETING..." << std::endl;
    return true;
}

// Call this ONLY after MEETING_STATUS_INMEETING
void SetupControllers() {
    // Audio
    IMeetingAudioController* audioCtrl = g_meetingService->GetMeetingAudioController();
    if (audioCtrl) {
        audioCtrl->JoinVoip();
        audioCtrl->MuteAudio(0, true);  // Mute self
    }
    
    // Video
    IMeetingVideoController* videoCtrl = g_meetingService->GetMeetingVideoController();
    // ...
    
    // Chat
    IMeetingChatController* chatCtrl = g_meetingService->GetMeetingChatController();
    // ...
}
```

### CRITICAL: Controller Availability

| When | Controllers Available? |
|------|----------------------|
| Before `MEETING_STATUS_INMEETING` | **NO** - Returns `nullptr` |
| After `MEETING_STATUS_INMEETING` | **YES** - Safe to use |
| After `MEETING_STATUS_ENDED` | **NO** - Pointers invalid |

**Common mistake**: Getting controllers right after `Join()` returns, before the join has completed. ALWAYS wait for the `MEETING_STATUS_INMEETING` callback!
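
One way to avoid this mistake is to route controller work through a gate that defers it until the meeting is live. `InMeetingGate` is a hypothetical helper, not an SDK class; the sketch assumes all calls happen on the message-loop thread, so it has no locking.

```cpp
#include <functional>
#include <utility>
#include <vector>

// Hypothetical helper: holds controller actions until they are safe to run.
// Assumption: single-threaded use from the message-loop thread.
class InMeetingGate {
public:
    // Runs the action now if in a meeting, otherwise queues it.
    void RunWhenInMeeting(std::function<void()> action) {
        if (inMeeting_) {
            action();
        } else {
            pending_.push_back(std::move(action));
        }
    }

    // Call on MEETING_STATUS_INMEETING: runs queued actions in order.
    void OnInMeeting() {
        inMeeting_ = true;
        std::vector<std::function<void()>> ready;
        ready.swap(pending_);
        for (auto& action : ready) action();
    }

    // Call on MEETING_STATUS_ENDED or MEETING_STATUS_FAILED: drops queued actions.
    void OnEnded() {
        inMeeting_ = false;
        pending_.clear();
    }

private:
    bool inMeeting_ = false;
    std::vector<std::function<void()>> pending_;
};
```

Fetch the controller inside each action rather than capturing a pointer, so nothing holds a controller past the end of the meeting.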

---

## Troubleshooting Steps

### Step 1: Check JWT Token

```cpp
std::cout << "JWT length: " << jwt_token.length() << std::endl;
std::cout << "JWT preview: " << jwt_token.substr(0, 30) << "..." << std::endl;
```

Expected output:
```
JWT length: 358
JWT preview: eyJhbGciOiJIUzI1NiIsInR5cCI...
```

### Step 2: Verify SDKAuth Return

```cpp
SDKError err = g_authService->SDKAuth(authContext);
std::cout << "SDKAuth returned: " << err << std::endl;
```

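- `0` (`SDKERR_SUCCESS`): The request was accepted; wait for the callback to get the actual result
- Non-zero: The call failed immediately; look up the `SDKError` value and check the JWT format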

### Step 3: Confirm Callback Fires

Add logging in `onAuthenticationReturn`:
```cpp
void onAuthenticationReturn(AuthResult ret) override {
    std::cout << "*** CALLBACK RECEIVED ***" << std::endl;  // First line!
    // ... rest of code ...
}
```

If you never see "CALLBACK RECEIVED", the most likely cause is a missing message loop!

### Step 4: Test Network

```cpp
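// Before SDKAuth (needs <cstdlib>; assumes curl is on PATH)
std::cout << "Testing network..." << std::endl;
int rc = std::system("curl -sI --max-time 10 -o NUL https://zoom.us");  // 0 if any HTTP response arrives
std::cout << (rc == 0 ? "zoom.us reachable" : "zoom.us NOT reachable") << std::endl;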
```

---

## See Also

- [Windows Message Loop](../troubleshooting/windows-message-loop.md) - Why callbacks don't fire
- [Build Errors](../troubleshooting/build-errors.md) - Compilation issues
- [JWT Token Generation](../../../oauth/SKILL.md) - Creating JWT tokens
- [Joining Meetings](../SKILL.md) - Next steps after authentication
