# Breakout Rooms Example

## Overview

This guide shows how to manage breakout rooms (BOs) in the Zoom Windows Meeting SDK. The breakout room APIs work with **both Default UI and Custom UI**.

---

## Understanding Breakout Room Roles

Breakout room functionality is split across **five distinct roles**, each exposed through its own interface. A user can hold several roles at the same time.

| Role | Interface | Capabilities |
|------|-----------|--------------|
| **Data** | `IBOData` | Read breakout room info, user assignments, names |
| **Admin** | `IBOAdmin` | Manage running BOs, receive help requests, assign users, broadcast |
| **Creator** | `IBOCreator` | Create/modify BOs, configure settings, preassign users |
| **Assistant** | `IBOAssistant` | Join any BO without assignment (minor role) |
| **Attendee** | `IBOAttendee` | Join assigned BO, request help from admin |

**Typical role combinations**:
- **Host**: Creator + Admin + Data
- **Co-host**: Admin + Data
- **Regular participant**: Attendee + Data
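
Because roles combine, an app often needs to ask "do I hold all of these roles right now?". A minimal sketch of one way to track that is a bitmask. `BORole`, `BORoleSet`, and `kPreassignRoles` are hypothetical app-side names, not SDK types.

```cpp
#include <cstdint>

// Hypothetical app-side flags (not SDK types): one bit per role
enum BORole : std::uint8_t {
    kRoleData      = 1 << 0,
    kRoleAdmin     = 1 << 1,
    kRoleCreator   = 1 << 2,
    kRoleAssistant = 1 << 3,
    kRoleAttendee  = 1 << 4,
};

// Hypothetical helper: the set of roles currently held
class BORoleSet {
public:
    void Grant(BORole role) { m_bits |= static_cast<unsigned>(role); }
    void Revoke(BORole role) { m_bits &= ~static_cast<unsigned>(role); }

    // True only when every role in the mask is held
    bool HasAll(unsigned roles) const { return (m_bits & roles) == roles; }

private:
    unsigned m_bits = 0;
};

// Preassigning by name needs Creator (to assign) and Data (to look up IDs)
constexpr unsigned kPreassignRoles = kRoleCreator | kRoleData;
```

With the typical combinations above, a host satisfies `HasAll(kPreassignRoles)`, while a co-host (Admin + Data) does not.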

---

## Step 1: Set Up Role Listener

First, implement `IMeetingBOControllerEvent` to receive role assignment callbacks:

**BOControllerEventListener.h**:
```cpp
#pragma once
#include <windows.h>
#include <cstdint>
#include <meeting_service_components/meeting_breakout_rooms_interface_v2.h>
#include <iostream>

using namespace ZOOM_SDK_NAMESPACE;

class BOControllerEventListener : public IMeetingBOControllerEvent {
public:
    // Role assignment callbacks - store interface pointers when received
    void onHasCreatorRightsNotification(IBOCreator* pCreatorObj) override {
        std::cout << "[BO] Received CREATOR role" << std::endl;
        m_boCreator = pCreatorObj;
    }
    
    void onHasAdminRightsNotification(IBOAdmin* pAdminObj) override {
        std::cout << "[BO] Received ADMIN role" << std::endl;
        m_boAdmin = pAdminObj;
    }
    
    void onHasAttendeeRightsNotification(IBOAttendee* pAttendeeObj) override {
        std::cout << "[BO] Received ATTENDEE role" << std::endl;
        m_boAttendee = pAttendeeObj;
    }
    
    void onHasDataHelperRightsNotification(IBOData* pDataHelperObj) override {
        std::cout << "[BO] Received DATA role" << std::endl;
        m_boData = pDataHelperObj;
    }
    
    void onHasAssistantRightsNotification(IBOAssistant* pAssistantObj) override {
        std::cout << "[BO] Received ASSISTANT role" << std::endl;
        m_boAssistant = pAssistantObj;
    }
    
    // Role removal callbacks - clear interface pointers
    void onLostCreatorRightsNotification() override {
        std::cout << "[BO] Lost CREATOR role" << std::endl;
        m_boCreator = nullptr;
    }
    
    void onLostAdminRightsNotification() override {
        std::cout << "[BO] Lost ADMIN role" << std::endl;
        m_boAdmin = nullptr;
    }
    
    void onLostAttendeeRightsNotification() override {
        std::cout << "[BO] Lost ATTENDEE role" << std::endl;
        m_boAttendee = nullptr;
    }
    
    void onLostDataHelperRightsNotification() override {
        std::cout << "[BO] Lost DATA role" << std::endl;
        m_boData = nullptr;
    }
    
    void onLostAssistantRightsNotification() override {
        std::cout << "[BO] Lost ASSISTANT role" << std::endl;
        m_boAssistant = nullptr;
    }
    
    // BO status changes
    void onNewBroadcastMessageReceived(const zchar_t* strMsg, unsigned int nSenderID) override {
        std::wcout << L"[BO] Broadcast message: " << strMsg << std::endl;
    }
    
    void onBOStopCountDown(unsigned int nSeconds) override {
        std::cout << "[BO] Rooms closing in " << nSeconds << " seconds" << std::endl;
    }
    
    void onHostInviteReturnToMainSession(const zchar_t* strName, IReturnToMainSessionHandler* pHandler) override {
        std::wcout << L"[BO] Host inviting back to main session from: " << strName << std::endl;
    }
    
    void onBOStatusChanged(BO_STATUS eStatus) override {
        std::cout << "[BO] Status changed: " << eStatus << std::endl;
    }
    
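    // If your SDK header declares further pure virtual callbacks, override them
    // here as well; otherwise this class stays abstract and cannot be instantiated
    
    // Accessors for stored interfaces (nullptr while the role is not held)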
    IBOCreator* GetCreator() { return m_boCreator; }
    IBOAdmin* GetAdmin() { return m_boAdmin; }
    IBOAttendee* GetAttendee() { return m_boAttendee; }
    IBOData* GetData() { return m_boData; }
    IBOAssistant* GetAssistant() { return m_boAssistant; }

private:
    IBOCreator* m_boCreator = nullptr;
    IBOAdmin* m_boAdmin = nullptr;
    IBOAttendee* m_boAttendee = nullptr;
    IBOData* m_boData = nullptr;
    IBOAssistant* m_boAssistant = nullptr;
};
```

**Register the listener**:
```cpp
void SetupBreakoutRoomListener() {
    IMeetingBOController* boController = meetingService->GetMeetingBOController();
    if (!boController) {
        std::cerr << "[BO] ERROR: Failed to get BO controller" << std::endl;
        return;
    }
    
    BOControllerEventListener* boListener = new BOControllerEventListener();
    boController->SetEvent(boListener);
    
    std::cout << "[BO] Breakout room listener registered" << std::endl;
}
```
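
A role can be revoked mid-meeting, at which point the listener resets its pointer to `nullptr`. It is therefore safer to fetch the interface at call time than to cache it elsewhere. A minimal sketch of that guard follows; `WithRole` and `RoleCallResult` are hypothetical helpers, and the action is assumed to return `bool` like the SDK calls in this guide.

```cpp
// Hypothetical result type: separates "role missing" from "call failed"
enum class RoleCallResult { Ok, Failed, RoleMissing };

// Hypothetical helper: runs the action only if the role pointer is set.
// Assumption: action(role) returns a value convertible to bool.
template <typename Role, typename Action>
RoleCallResult WithRole(Role* role, Action action) {
    if (!role) {
        return RoleCallResult::RoleMissing;
    }
    return action(role) ? RoleCallResult::Ok : RoleCallResult::Failed;
}
```

Given a `BOControllerEventListener` named `listener`, a call might look like `WithRole(listener.GetAdmin(), [](IBOAdmin* a) { return a->StopBO(); })`.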

---

## Step 2: Creator Role - Create & Configure Breakout Rooms

If you're the host, you'll receive the Creator role and can create rooms:

```cpp
void CreateBreakoutRooms(IBOCreator* creator) {
    if (!creator) {
        std::cerr << "[BO] ERROR: No creator role" << std::endl;
        return;
    }
    
    // Option A: Create single room
    bool success = creator->CreateBO(L"Discussion Room 1");
    std::cout << "[BO] Create room 1: " << (success ? "OK" : "FAILED") << std::endl;
    
    success = creator->CreateBO(L"Discussion Room 2");
    std::cout << "[BO] Create room 2: " << (success ? "OK" : "FAILED") << std::endl;
    
    // Option B: Batch create rooms
    IList<const zchar_t*>* roomNames = /* your list of names */;
    success = creator->CreateGroupBO(roomNames);
    std::cout << "[BO] Batch create: " << (success ? "OK" : "FAILED") << std::endl;
}
```
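
When the room count is only known at runtime, Option A can be driven from generated names. A minimal sketch, assuming `zchar_t` is `wchar_t` on Windows and that `CreateBO` yields a value testable as `bool`, as it is used above. `MakeRoomNames` and `CreateRoomsOneByOne` are hypothetical helpers; the template parameter stands in for `IBOCreator`.

```cpp
#include <string>
#include <vector>

// Hypothetical helper: builds "<prefix> 1" through "<prefix> <count>"
std::vector<std::wstring> MakeRoomNames(const std::wstring& prefix, int count) {
    std::vector<std::wstring> names;
    for (int i = 1; i <= count; i++) {
        names.push_back(prefix + L" " + std::to_wstring(i));
    }
    return names;
}

// Hypothetical helper: returns how many CreateBO calls reported success.
// Assumption: Creator exposes CreateBO(const wchar_t*), like IBOCreator above.
template <typename Creator>
int CreateRoomsOneByOne(Creator* creator, const std::vector<std::wstring>& names) {
    if (!creator) return 0;
    
    int accepted = 0;
    for (const std::wstring& name : names) {
        if (creator->CreateBO(name.c_str())) {
            accepted++;
        }
    }
    return accepted;
}
```

Comparing the returned count with `names.size()` shows whether any request was rejected outright.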

**Configure breakout room options**:
```cpp
void ConfigureBreakoutRooms(IBOCreator* creator) {
    if (!creator) return;
    
    BOOption option;
    
    // Timer settings
    option.IsBOTimerEnabled = true;
    option.timerDuration = 15;  // 15 minutes
    option.IsTimerAutoStopBOEnabled = true;  // Auto-close after timer
    
    // Countdown before closing
    option.countdown = BOStopCountdown_Seconds_60;  // 60 second warning
    
    // Participant permissions
    option.IsParticipantCanChooseBO = true;      // Participants can self-select room
    option.IsParticipantCanReturnToMainSessionAtAnyTime = true;
    option.IsAutoMoveAllAssignedParticipantsEnabled = true;
    
    // For webinars
    option.IsPanelistCanChooseBO = true;
    option.IsAttendeeCanChooseBO = true;
    option.IsAttendeeContained = true;
    
    // User limits per room
    option.IsUserConfigMaxRoomUserLimitsEnabled = true;
    option.nUserConfigMaxRoomUserLimits = 10;
    
    bool success = creator->SetBOOption(option);
    std::cout << "[BO] Configure options: " << (success ? "OK" : "FAILED") << std::endl;
}
```
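
A per-room limit implies a minimum number of rooms if everyone is to get a seat. A minimal sketch of that arithmetic, assuming `nUserConfigMaxRoomUserLimits` caps each room independently. `RoomsNeeded` is a hypothetical helper, and treating `0` as "no limit" is this sketch's convention, not documented SDK behavior.

```cpp
// Hypothetical helper: smallest room count that seats every participant.
// Assumption: maxPerRoom == 0 means "no limit" in this sketch only.
unsigned RoomsNeeded(unsigned participants, unsigned maxPerRoom) {
    if (participants == 0) return 0;
    if (maxPerRoom == 0) return 1;
    
    // Integer ceiling division: round up when there is a remainder
    return participants / maxPerRoom + (participants % maxPerRoom != 0 ? 1 : 0);
}
```

With the limit of 10 configured above, 23 participants need `RoomsNeeded(23, 10)`, which is 3 rooms.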

**Preassign users to rooms** (before rooms start):
```cpp
void PreassignUser(IBOCreator* creator, IBOData* data, const zchar_t* userName, const zchar_t* roomName) {
    if (!creator || !data) return;
    
    // Find user ID
    IList<const zchar_t*>* unassignedUsers = data->GetUnassignedUserList();
    const zchar_t* userId = nullptr;
    
    for (int i = 0; i < unassignedUsers->GetCount(); i++) {
        const zchar_t* uid = unassignedUsers->GetItem(i);
        if (wcscmp(data->GetBOUserName(uid), userName) == 0) {
            userId = uid;
            break;
        }
    }
    
    if (!userId) {
        std::wcerr << L"[BO] User not found: " << userName << std::endl;
        return;
    }
    
    // Find room ID
    IList<const zchar_t*>* roomIds = data->GetBOMeetingIDList();
    const zchar_t* roomId = nullptr;
    
    for (int i = 0; i < roomIds->GetCount(); i++) {
        const zchar_t* rid = roomIds->GetItem(i);
        IBOMeeting* room = data->GetBOMeetingByID(rid);
        if (room && wcscmp(room->GetBOName(), roomName) == 0) {
            roomId = rid;
            break;
        }
    }
    
    if (!roomId) {
        std::wcerr << L"[BO] Room not found: " << roomName << std::endl;
        return;
    }
    
    // Assign user to room
    bool success = creator->AssignUserToBO(userId, roomId);
    std::wcout << L"[BO] Assign " << userName << L" to " << roomName << L": " 
               << (success ? L"OK" : L"FAILED") << std::endl;
}
```
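
Assigning by name suits a fixed roster. To spread everyone evenly instead, one option is a round-robin plan over the IDs. A minimal sketch, assuming the IDs from `GetUnassignedUserList()` and `GetBOMeetingIDList()` have been copied into `std::wstring` vectors first; `PlanRoundRobin` and `Assignment` are hypothetical names.

```cpp
#include <cstddef>
#include <string>
#include <utility>
#include <vector>

// Hypothetical type: (user ID, room ID)
using Assignment = std::pair<std::wstring, std::wstring>;

// Hypothetical helper: user i goes to room (i mod room count),
// so room sizes differ by at most one
std::vector<Assignment> PlanRoundRobin(const std::vector<std::wstring>& userIds,
                                       const std::vector<std::wstring>& roomIds) {
    std::vector<Assignment> plan;
    if (roomIds.empty()) return plan;  // Nothing to assign to
    
    for (std::size_t i = 0; i < userIds.size(); i++) {
        plan.emplace_back(userIds[i], roomIds[i % roomIds.size()]);
    }
    return plan;
}
```

Each pair can then be passed to `creator->AssignUserToBO(a.first.c_str(), a.second.c_str())`. Planning on copies avoids iterating the unassigned list while assignments may be changing it.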

---

## Step 3: Admin Role - Manage Running Breakout Rooms

Once rooms are created and users are assigned, the Admin role starts and stops them:

```cpp
void StartBreakoutRooms(IBOAdmin* admin) {
    if (!admin) {
        std::cerr << "[BO] ERROR: No admin role" << std::endl;
        return;
    }
    
    if (!admin->CanStartBO()) {
        std::cerr << "[BO] Cannot start BOs - check if rooms are created and users assigned" << std::endl;
        return;
    }
    
    bool success = admin->StartBO();
    std::cout << "[BO] Start rooms: " << (success ? "OK" : "FAILED") << std::endl;
}

void StopBreakoutRooms(IBOAdmin* admin) {
    if (!admin) return;
    
    bool success = admin->StopBO();
    std::cout << "[BO] Stop rooms: " << (success ? "OK" : "FAILED") << std::endl;
}
```

**Assign users to RUNNING rooms**:
```cpp
void AssignUserToRunningRoom(IBOAdmin* admin, const zchar_t* userId, const zchar_t* roomId) {
    if (!admin) return;
    
    bool success = admin->AssignNewUserToRunningBO(userId, roomId);
    std::cout << "[BO] Assign to running room: " << (success ? "OK" : "FAILED") << std::endl;
}

void SwitchUserRoom(IBOAdmin* admin, const zchar_t* userId, const zchar_t* newRoomId) {
    if (!admin) return;
    
    bool success = admin->SwitchAssignedUserToRunningBO(userId, newRoomId);
    std::cout << "[BO] Switch user room: " << (success ? "OK" : "FAILED") << std::endl;
}
```
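
There are three assignment calls, and the right one depends on whether rooms are running and whether the user already has a room. A minimal sketch of that dispatch follows. `PlaceUser` is a hypothetical helper, the two flags are assumed to be tracked by the app, and the template parameters stand in for `IBOCreator` and `IBOAdmin`.

```cpp
// Hypothetical helper: routes to the call that matches the current state.
// Assumption: the app tracks roomsRunning and alreadyAssigned itself.
template <typename Creator, typename Admin>
bool PlaceUser(Creator* creator, Admin* admin,
               bool roomsRunning, bool alreadyAssigned,
               const wchar_t* userId, const wchar_t* roomId) {
    if (!roomsRunning) {
        // Before start: preassignment belongs to the Creator role
        return creator && creator->AssignUserToBO(userId, roomId);
    }
    
    // After start: both remaining calls belong to the Admin role
    if (!admin) return false;
    return alreadyAssigned
        ? admin->SwitchAssignedUserToRunningBO(userId, roomId)
        : admin->AssignNewUserToRunningBO(userId, roomId);
}
```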

**Broadcast message to all rooms**:
```cpp
void BroadcastMessage(IBOAdmin* admin, const wchar_t* message) {
    if (!admin) return;
    
    bool success = admin->BroadcastMessage(message);
    std::wcout << L"[BO] Broadcast: " << (success ? L"OK" : L"FAILED") << std::endl;
}
```

**Handle help requests**:
```cpp
class BOAdminEventListener : public IBOAdminEvent {
public:
    void onHelpRequestReceived(const zchar_t* strUserID) override {
        std::cout << "[BO] Help request from user: " << strUserID << std::endl;
        
        // Option 1: Join their room to help
        m_admin->JoinBOByUserRequest(strUserID);
        
        // Option 2: Ignore the request
        // m_admin->IgnoreUserHelpRequest(strUserID);
    }
    
    void onStartBOError(BOControllerError errCode) override {
        std::cerr << "[BO] Start error: " << errCode << std::endl;
    }
    
    void onBOEndTimerUpdated(int remaining, bool isTimesUpNotice) override {
        std::cout << "[BO] Timer: " << remaining << " seconds remaining" << std::endl;
    }
    
    void SetAdmin(IBOAdmin* admin) { m_admin = admin; }

private:
    IBOAdmin* m_admin = nullptr;
};
```
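
Joining on every request would pull the admin from room to room when several requests arrive close together. One alternative is to queue them and handle one at a time. A minimal sketch, assuming callbacks and UI code run on the same thread; `HelpRequestQueue` is a hypothetical app-side class.

```cpp
#include <algorithm>
#include <deque>
#include <string>

// Hypothetical helper: first-in, first-out queue of pending help requests.
// Assumption: single-threaded access (add a mutex otherwise).
class HelpRequestQueue {
public:
    // Copies the ID; returns false for null or already-queued users
    bool Push(const wchar_t* userId) {
        if (!userId) return false;
        std::wstring id(userId);
        if (std::find(m_pending.begin(), m_pending.end(), id) != m_pending.end()) {
            return false;
        }
        m_pending.push_back(id);
        return true;
    }
    
    // Moves the oldest request into userId; returns false when empty
    bool Pop(std::wstring& userId) {
        if (m_pending.empty()) return false;
        userId = m_pending.front();
        m_pending.pop_front();
        return true;
    }

private:
    std::deque<std::wstring> m_pending;
};
```

`onHelpRequestReceived` would call `Push(strUserID)`, and the admin UI would call `Pop` followed by `JoinBOByUserRequest` or `IgnoreUserHelpRequest`.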

---

## Step 4: Data Role - Read Breakout Room Information

The Data role gives read access to rooms, user names, and assignments:

```cpp
void ListBreakoutRooms(IBOData* data) {
    if (!data) return;
    
    IList<const zchar_t*>* roomIds = data->GetBOMeetingIDList();
    if (!roomIds) {
        std::cout << "[BO] No breakout rooms" << std::endl;
        return;
    }
    
    std::cout << "[BO] Found " << roomIds->GetCount() << " breakout rooms:" << std::endl;
    
    for (int i = 0; i < roomIds->GetCount(); i++) {
        const zchar_t* roomId = roomIds->GetItem(i);
        IBOMeeting* room = data->GetBOMeetingByID(roomId);
        
        if (room) {
            std::wcout << L"  Room: " << room->GetBOName() << std::endl;
            
            // List users in this room
            IList<const zchar_t*>* users = room->GetBOUserList();
            if (users) {
                for (int j = 0; j < users->GetCount(); j++) {
                    const zchar_t* userId = users->GetItem(j);
                    BO_USER_STATUS status = room->GetBOUserStatus(userId);
                    std::wcout << L"    - " << data->GetBOUserName(userId) 
                               << L" (status: " << status << L")" << std::endl;
                }
            }
        }
    }
}

void ListUnassignedUsers(IBOData* data) {
    if (!data) return;
    
    IList<const zchar_t*>* unassigned = data->GetUnassignedUserList();
    if (!unassigned || unassigned->GetCount() == 0) {
        std::cout << "[BO] No unassigned users" << std::endl;
        return;
    }
    
    std::cout << "[BO] Unassigned users:" << std::endl;
    for (int i = 0; i < unassigned->GetCount(); i++) {
        const zchar_t* userId = unassigned->GetItem(i);
        std::wcout << L"  - " << data->GetBOUserName(userId);
        if (data->IsBOUserMyself(userId)) {
            std::wcout << L" (me)";
        }
        std::wcout << std::endl;
    }
}
```

**Listen for data updates**:
```cpp
class BODataEventListener : public IBODataEvent {
public:
    void onBOInfoUpdated(const zchar_t* strBOID) override {
        std::cout << "[BO] Room info updated: " << strBOID << std::endl;
    }
    
    void OnBOListInfoUpdated() override {
        std::cout << "[BO] Room list updated" << std::endl;
    }
    
    void onUnAssignedUserUpdated() override {
        std::cout << "[BO] Unassigned user list updated" << std::endl;
    }
};

// Register: data->SetEvent(new BODataEventListener());
```
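
These callbacks signal that something changed but carry little or no data, so the app has to re-read from `IBOData`. A minimal sketch of a lazily refreshed cache follows. `RoomDirectory` is a hypothetical class, and the reload function is assumed to copy room IDs and names out of `IBOData` as in `ListBreakoutRooms`.

```cpp
#include <functional>
#include <map>
#include <string>
#include <utility>

// Hypothetical helper: caches room ID -> room name and reloads on demand
class RoomDirectory {
public:
    using Snapshot = std::map<std::wstring, std::wstring>;
    
    // Assumption: reload() reads IBOData and returns owned copies of the strings
    explicit RoomDirectory(std::function<Snapshot()> reload)
        : m_reload(std::move(reload)) {}
    
    // Call from onBOInfoUpdated / OnBOListInfoUpdated
    void MarkStale() { m_stale = true; }
    
    // Reloads only if an update arrived since the last read
    const Snapshot& Rooms() {
        if (m_stale) {
            m_rooms = m_reload();
            m_stale = false;
        }
        return m_rooms;
    }

private:
    std::function<Snapshot()> m_reload;
    Snapshot m_rooms;
    bool m_stale = true;  // Forces a load on first access
};
```

Marking the cache stale keeps the callbacks cheap, and a burst of updates collapses into a single reload.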

---

## Step 5: Attendee Role - Join & Leave Breakout Rooms

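As a regular participant, use the Attendee role to join your assigned room, return to the main session, or ask the host for help: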

```cpp
void JoinMyBreakoutRoom(IBOAttendee* attendee) {
    if (!attendee) {
        std::cerr << "[BO] ERROR: No attendee role" << std::endl;
        return;
    }
    
    // Get your assigned room name
    const zchar_t* roomName = attendee->GetBoName();
    std::wcout << L"[BO] Your assigned room: " << roomName << std::endl;
    
    // Join the room
    bool success = attendee->JoinBo();
    std::cout << "[BO] Join room: " << (success ? "OK" : "FAILED") << std::endl;
}

void LeaveBreakoutRoom(IBOAttendee* attendee) {
    if (!attendee) return;
    
    if (!attendee->IsCanReturnMainSession()) {
        std::cerr << "[BO] Cannot return to main session (disabled by host)" << std::endl;
        return;
    }
    
    bool success = attendee->LeaveBo();
    std::cout << "[BO] Leave room: " << (success ? "OK" : "FAILED") << std::endl;
}

void RequestHelpFromHost(IBOAttendee* attendee) {
    if (!attendee) return;
    
    // Only request help if host is NOT already in your room
    if (attendee->IsHostInThisBO()) {
        std::cout << "[BO] Host is already in this room" << std::endl;
        return;
    }
    
    bool success = attendee->RequestForHelp();
    std::cout << "[BO] Help request: " << (success ? "sent" : "FAILED") << std::endl;
}
```
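
In a Custom UI, the same checks can decide which buttons to enable before the user clicks. A minimal sketch, assuming the app tracks whether the user is currently inside a room. `AttendeeButtons` and `ComputeButtons` are hypothetical names, and the template parameter stands in for `IBOAttendee`.

```cpp
// Hypothetical UI state: true means the button is enabled
struct AttendeeButtons {
    bool join;
    bool leave;
    bool askForHelp;
};

// Assumption: inBreakoutRoom is tracked by the app
template <typename Attendee>
AttendeeButtons ComputeButtons(Attendee* attendee, bool inBreakoutRoom) {
    if (!attendee) return {false, false, false};       // Role not held
    if (!inBreakoutRoom) return {true, false, false};  // Can only join
    
    // Inside a room: mirror the guards in LeaveBreakoutRoom and RequestHelpFromHost
    return {false, attendee->IsCanReturnMainSession(), !attendee->IsHostInThisBO()};
}
```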

---

## Step 6: Assistant Role - Join Any Room

Co-hosts typically get the Assistant role:

```cpp
void JoinAnyRoom(IBOAssistant* assistant, const zchar_t* roomId) {
    if (!assistant) return;
    
    bool success = assistant->JoinBO(roomId);
    std::cout << "[BO] Join room: " << (success ? "OK" : "FAILED") << std::endl;
}

void LeaveCurrentRoom(IBOAssistant* assistant) {
    if (!assistant) return;
    
    bool success = assistant->LeaveBO();
    std::cout << "[BO] Leave room: " << (success ? "OK" : "FAILED") << std::endl;
}
```
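
Since `JoinBO` accepts any room ID, an assistant can cycle through the rooms in turn. A minimal sketch of picking the next stop, assuming the room IDs have been copied from `GetBOMeetingIDList()`; `NextRoomId` is a hypothetical helper.

```cpp
#include <algorithm>
#include <string>
#include <vector>

// Hypothetical helper: returns the room after currentId, wrapping at the end.
// Falls back to the first room if currentId is not in the list,
// and returns an empty string when there are no rooms.
std::wstring NextRoomId(const std::vector<std::wstring>& roomIds,
                        const std::wstring& currentId) {
    if (roomIds.empty()) return L"";
    
    auto it = std::find(roomIds.begin(), roomIds.end(), currentId);
    if (it == roomIds.end() || ++it == roomIds.end()) {
        return roomIds.front();
    }
    return *it;
}
```

A non-empty result can be passed to `JoinAnyRoom(assistant, next.c_str())`.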

---

## Error Codes

| Code | Name | Description |
|------|------|-------------|
| 0 | `BOControllerError_NULL_POINTER` | BO controller is null - SDK not initialized |
| 1 | `BOControllerError_WRONG_CURRENT_STATUS` | Incorrect current status |
| 2 | `BOControllerError_TOKEN_NOT_READY` | Token is not ready |
| 3 | `BOControllerError_NO_PRIVILEGE` | No privilege to perform action |
| 4 | `BOControllerError_BO_LIST_IS_UPLOADING` | BO list is being uploaded |
| 5 | `BOControllerError_UPLOAD_FAIL` | BO list upload failed |
| 6 | `BOControllerError_NO_ONE_HAS_BEEN_ASSIGNED` | Cannot start - no users assigned |
| 100 | `BOControllerError_UNKNOWN` | Unknown error |

---

## Complete Workflow Example

```cpp
void OnInMeeting() {
    // Set up listener first
    SetupBreakoutRoomListener();
    
    // Wait for role callbacks...
}

void OnCreatorRoleReceived(IBOCreator* creator, IBOData* data) {
    if (!creator) return;
    
    // Step 1: Configure options
    ConfigureBreakoutRooms(creator);
    
    // Step 2: Create rooms
    creator->CreateBO(L"Team Alpha");
    creator->CreateBO(L"Team Beta");
    
    // Step 3: Wait for onCreateBOResponse callback...
}

void OnRoomsCreated(IBOCreator* creator, IBOData* data, IBOAdmin* admin) {
    // Step 4: Assign users
    PreassignUser(creator, data, L"John", L"Team Alpha");
    PreassignUser(creator, data, L"Jane", L"Team Beta");
    
    // Step 5: Start rooms
    StartBreakoutRooms(admin);
}

void OnAttendeeRoleReceived(IBOAttendee* attendee) {
    // As a participant, join your assigned room
    JoinMyBreakoutRoom(attendee);
}
```
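
`OnRoomsCreated` needs three roles plus confirmation that both rooms exist, and each of those arrives through a separate callback. A minimal sketch of a gate that fires once all conditions hold, assuming callbacks may come in any order on a single thread; `BOStartGate` is a hypothetical app-side class.

```cpp
#include <functional>
#include <utility>

// Hypothetical helper: runs onReady exactly once when all prerequisites are met.
// Assumption: all methods are called from the same thread.
class BOStartGate {
public:
    BOStartGate(int expectedRooms, std::function<void()> onReady)
        : m_expectedRooms(expectedRooms), m_onReady(std::move(onReady)) {}
    
    // Pass true from onHas...RightsNotification, false from onLost...
    void SetCreator(bool held) { m_creator = held; TryFire(); }
    void SetAdmin(bool held) { m_admin = held; TryFire(); }
    void SetData(bool held) { m_data = held; TryFire(); }
    
    // Call once per successful room creation response
    void RoomCreated() { m_createdRooms++; TryFire(); }

private:
    void TryFire() {
        bool ready = m_creator && m_admin && m_data &&
                     m_createdRooms >= m_expectedRooms;
        if (ready && !m_fired) {
            m_fired = true;  // Later events must not start the rooms again
            m_onReady();
        }
    }
    
    int m_expectedRooms;
    std::function<void()> m_onReady;
    int m_createdRooms = 0;
    bool m_creator = false, m_admin = false, m_data = false, m_fired = false;
};
```

For this workflow, the gate would be built with `expectedRooms = 2` and an `onReady` that calls `OnRoomsCreated` with the listener's current interface pointers.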

---

## Related Documentation

- [Common Issues](../troubleshooting/common-issues.md) - Error code reference
- [Interface Methods](../references/interface-methods.md) - Complete interface reference
- [Custom UI Architecture](../concepts/custom-ui-architecture.md) - How UI works with breakout rooms

---

**Last Updated**: Based on Zoom Windows Meeting SDK v6.7.2.26830
