# Meeting Chat - Send and Receive Messages

## Overview

The Meeting SDK exposes in-meeting chat through `IMeetingChatController`. You can:
- Send messages to all participants or to a specific user
- Receive incoming chat messages
- Apply rich text formatting (bold, italic, links, colors)
- Handle file transfers
- Reply in threaded conversations

## Architecture

```
IMeetingService
    └── GetMeetingChatController() → IMeetingChatController
                                         ├── SetEvent(IMeetingChatCtrlEvent*)
                                         ├── GetChatMessageBuilder() → IChatMsgInfoBuilder
                                         ├── SendChatMsgTo(IChatMsgInfo*)
                                         └── GetChatStatus()
```

## Required Headers

```cpp
#include <windows.h>  // Include first: the SDK headers rely on Win32 types
#include <meeting_service_interface.h>
#include <meeting_service_components/meeting_chat_interface.h>
```

## Step 1: Implement the Chat Event Listener

```cpp
// MeetingChatEventListener.h
#pragma once
#include <windows.h>  // Include first: the SDK headers rely on Win32 types
#include <meeting_service_components/meeting_chat_interface.h>

class MeetingChatEventListener : public ZOOMSDK::IMeetingChatCtrlEvent {
public:
    MeetingChatEventListener() = default;
    virtual ~MeetingChatEventListener() = default;

    // Called when a new chat message arrives
    virtual void onChatMsgNotification(
        ZOOMSDK::IChatMsgInfo* chatMsg,
        const zchar_t* content
    ) override;

    // Called when chat privileges change
    virtual void onChatStatusChangedNotification(
        ZOOMSDK::ChatStatus* status
    ) override;

    // Called when a message is deleted
    virtual void onChatMsgDeleteNotification(
        const zchar_t* msgID,
        ZOOMSDK::SDKChatMessageDeleteType deleteBy
    ) override;

    // Called when a message is edited
    virtual void onChatMessageEditNotification(
        ZOOMSDK::IChatMsgInfo* chatMsg
    ) override;

    // Called when meeting chat sharing status changes
    virtual void onShareMeetingChatStatusChanged(bool isStart) override;

    // File transfer callbacks
    virtual void onFileSendStart(ZOOMSDK::ISDKFileSender* sender) override;
    virtual void onFileReceived(ZOOMSDK::ISDKFileReceiver* receiver) override;
    virtual void onFileTransferProgress(ZOOMSDK::SDKFileTransferInfo* info) override;
};
```

```cpp
// MeetingChatEventListener.cpp
#include "MeetingChatEventListener.h"
#include <iostream>

using namespace ZOOMSDK;

void MeetingChatEventListener::onChatMsgNotification(
    IChatMsgInfo* chatMsg,
    const zchar_t* content
) {
    if (chatMsg && content) {
        // Get sender information
        unsigned int senderId = chatMsg->GetSenderUserId();
        const zchar_t* senderName = chatMsg->GetSenderDisplayName();
        
        // Get message details
        const zchar_t* msgContent = chatMsg->GetContent();
        SDKChatMessageType msgType = chatMsg->GetChatMessageType();
        
        std::wcout << L"[Chat] " << senderName << L": " << msgContent << std::endl;
        
        // Check message type
        switch (msgType) {
            case SDKChatMessageType_To_All:
                std::cout << "  (sent to everyone)" << std::endl;
                break;
            case SDKChatMessageType_To_Individual:
                std::cout << "  (private message)" << std::endl;
                break;
            case SDKChatMessageType_To_WaitingRoomUsers:
                std::cout << "  (to waiting room)" << std::endl;
                break;
        }
        
        // Check if this is a threaded reply
        const zchar_t* threadId = chatMsg->GetThreadID();
        if (threadId && wcslen(threadId) > 0) {
            std::wcout << L"  Thread ID: " << threadId << std::endl;
        }
    }
}

void MeetingChatEventListener::onChatStatusChangedNotification(ChatStatus* status) {
    if (status) {
        std::cout << "Chat status changed" << std::endl;
        // Check what chat privileges are available
    }
}

void MeetingChatEventListener::onChatMsgDeleteNotification(
    const zchar_t* msgID,
    SDKChatMessageDeleteType deleteBy
) {
    std::wcout << L"Message deleted: " << msgID << std::endl;
    switch (deleteBy) {
        case SDKChatMessageDeleteType_By_Self:
            std::cout << "  (deleted by sender)" << std::endl;
            break;
        case SDKChatMessageDeleteType_By_Host:
            std::cout << "  (deleted by host)" << std::endl;
            break;
        case SDKChatMessageDeleteType_By_DLP:
            std::cout << "  (deleted by DLP policy)" << std::endl;
            break;
    }
}

void MeetingChatEventListener::onChatMessageEditNotification(IChatMsgInfo* chatMsg) {
    if (chatMsg) {
        std::wcout << L"Message edited: " << chatMsg->GetContent() << std::endl;
    }
}

void MeetingChatEventListener::onShareMeetingChatStatusChanged(bool isStart) {
    std::cout << "Share meeting chat: " << (isStart ? "started" : "stopped") << std::endl;
}

void MeetingChatEventListener::onFileSendStart(ISDKFileSender* sender) {
    std::cout << "File send started" << std::endl;
}

void MeetingChatEventListener::onFileReceived(ISDKFileReceiver* receiver) {
    std::cout << "File received" << std::endl;
}

void MeetingChatEventListener::onFileTransferProgress(SDKFileTransferInfo* info) {
    // Handle file transfer progress
}
```
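
If messages are processed outside the callback (for example on a worker thread), it is safer to copy them than to keep SDK pointers. A minimal sketch for Windows, where `zchar_t` is `wchar_t`. `ChatSnapshot`, `copyOrEmpty`, `snapshot`, and `ChatInbox` are hypothetical helpers, not SDK types.

```cpp
#include <mutex>
#include <queue>
#include <string>
#include <utility>

// Hypothetical owned copy of the fields the listener reads from IChatMsgInfo.
struct ChatSnapshot {
    unsigned int senderId = 0;
    std::wstring senderName;
    std::wstring content;
    std::wstring threadId;
};

// Treats a null string as empty; constructing std::wstring from nullptr is undefined.
inline std::wstring copyOrEmpty(const wchar_t* s) {
    return s ? std::wstring(s) : std::wstring();
}

// Msg is any type with the IChatMsgInfo getters used in the listener.
template <typename Msg>
ChatSnapshot snapshot(Msg& msg) {
    ChatSnapshot s;
    s.senderId = msg.GetSenderUserId();
    s.senderName = copyOrEmpty(msg.GetSenderDisplayName());
    s.content = copyOrEmpty(msg.GetContent());
    s.threadId = copyOrEmpty(msg.GetThreadID());
    return s;
}

// Hypothetical mutex-protected FIFO shared by the callback and a worker thread.
class ChatInbox {
public:
    void push(ChatSnapshot msg) {
        std::lock_guard<std::mutex> lock(mutex_);
        queue_.push(std::move(msg));
    }

    // Moves the oldest message into `out`; returns false if the inbox is empty.
    bool tryPop(ChatSnapshot& out) {
        std::lock_guard<std::mutex> lock(mutex_);
        if (queue_.empty()) return false;
        out = std::move(queue_.front());
        queue_.pop();
        return true;
    }

private:
    std::mutex mutex_;
    std::queue<ChatSnapshot> queue_;
};
```

Inside `onChatMsgNotification`, `inbox.push(snapshot(*chatMsg))` keeps the callback short and leaves slow work to the consumer.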

## Step 2: Initialize Chat Controller

```cpp
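#include <windows.h>
#include <iostream>
#include <meeting_service_interface.h>
#include "MeetingChatEventListener.h"

using namespace ZOOMSDK;

// Global variables
IMeetingChatController* g_chatController = nullptr;
MeetingChatEventListener* g_chatListener = nullptr;

void initializeChat(IMeetingService* meetingService) {
    if (!meetingService) return;
    
    // Get the chat controller
    g_chatController = meetingService->GetMeetingChatController();
    if (!g_chatController) {
        std::cerr << "Failed to get chat controller" << std::endl;
        return;
    }
    
    // Create the listener once so repeated calls do not leak it, then register it
    if (!g_chatListener) {
        g_chatListener = new MeetingChatEventListener();
    }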
    SDKError err = g_chatController->SetEvent(g_chatListener);
    if (err != SDKERR_SUCCESS) {
        std::cerr << "Failed to set chat event listener: " << err << std::endl;
        return;
    }
    
    std::cout << "Chat controller initialized" << std::endl;
}
```

## Step 3: Send Chat Messages

### Simple Text Message (To Everyone)

```cpp
void sendMessageToAll(const wchar_t* message) {
    if (!g_chatController) return;
    
    // Get the message builder
    IChatMsgInfoBuilder* builder = g_chatController->GetChatMessageBuilder();
    if (!builder) {
        std::cerr << "Failed to get message builder" << std::endl;
        return;
    }
    
    // Reset any state from a previous message, then set the fields
    builder->Clear();
    builder->SetContent(message);
    builder->SetReceiver(0);  // 0 = everyone
    builder->SetMessageType(SDKChatMessageType_To_All);
    
    // Build and send
    IChatMsgInfo* msgInfo = builder->Build();
    if (msgInfo) {
        SDKError err = g_chatController->SendChatMsgTo(msgInfo);
        if (err == SDKERR_SUCCESS) {
            std::cout << "Message sent successfully" << std::endl;
        } else {
            std::cerr << "Failed to send message: " << err << std::endl;
        }
    }
}
```

### Private Message (To Specific User)

```cpp
void sendPrivateMessage(unsigned int userId, const wchar_t* message) {
    if (!g_chatController) return;
    
    IChatMsgInfoBuilder* builder = g_chatController->GetChatMessageBuilder();
    if (!builder) return;
    
    builder->Clear();  // Reset any state from a previous message
    builder->SetContent(message);
    builder->SetReceiver(userId);  // Specific user ID
    builder->SetMessageType(SDKChatMessageType_To_Individual);
    
    IChatMsgInfo* msgInfo = builder->Build();
    if (msgInfo) {
        SDKError err = g_chatController->SendChatMsgTo(msgInfo);
        if (err == SDKERR_SUCCESS) {
            std::cout << "Private message sent" << std::endl;
        } else {
            std::cerr << "Failed to send private message: " << err << std::endl;
        }
    }
}
```
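
The broadcast and private examples differ only in the receiver and message type. A small sketch that derives the type from the receiver, using the `0 = everyone` convention from this guide. `buildPlainMessage` is a hypothetical helper; it is templated so it does not depend on the SDK headers.

```cpp
// Hypothetical helper: fills the builder for a plain-text message.
// Receiver 0 selects `toAll`; any other user ID selects `toIndividual`.
// Returns nullptr for null or empty text instead of building an empty message.
template <typename Builder, typename MsgType>
auto buildPlainMessage(Builder& builder, const wchar_t* text, unsigned int receiver,
                       MsgType toAll, MsgType toIndividual)
    -> decltype(builder.Build()) {
    if (!text || text[0] == L'\0') return nullptr;

    builder.Clear();  // Drop state left over from the previous message
    builder.SetContent(text);
    builder.SetReceiver(receiver);
    builder.SetMessageType(receiver == 0 ? toAll : toIndividual);
    return builder.Build();
}
```

With the SDK types, the call would look like `buildPlainMessage(*builder, L"Hi", userId, SDKChatMessageType_To_All, SDKChatMessageType_To_Individual)`, and a non-null result is passed to `SendChatMsgTo()`.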

### Rich Text Message with Formatting

```cpp
void sendFormattedMessage() {
    if (!g_chatController) return;
    
    IChatMsgInfoBuilder* builder = g_chatController->GetChatMessageBuilder();
    if (!builder) return;
    
    // Set content: "Hello, this is BOLD and this is italic"
    const wchar_t* content = L"Hello, this is BOLD and this is italic";
    builder->SetContent(content);
    builder->SetReceiver(0);
    builder->SetMessageType(SDKChatMessageType_To_All);
    
    // Apply bold to "BOLD" (positions 14-17, 0-indexed)
    builder->SetBold(14, 18);
    
    // Apply italic to "italic" (positions 32-37)
    builder->SetItalic(32, 38);
    
    // Build and send
    IChatMsgInfo* msgInfo = builder->Build();
    if (msgInfo) {
        g_chatController->SendChatMsgTo(msgInfo);
    }
}
```
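
Counting positions by hand invites off-by-one errors. A minimal sketch that computes the range from the text instead, assuming (as the examples in this guide do) that `end` is one past the last styled character. `StyleRange` and `findStyleRange` are hypothetical names.

```cpp
#include <string>

// Hypothetical half-open range [start, end) for SetBold, SetItalic, and similar calls.
struct StyleRange {
    unsigned int start;
    unsigned int end;  // Assumption: exclusive end position
};

// Locates the first occurrence of `needle` in `content`.
// Returns false (leaving `out` unchanged) if needle is empty or not found.
bool findStyleRange(const std::wstring& content, const std::wstring& needle,
                    StyleRange& out) {
    if (needle.empty()) return false;
    const std::wstring::size_type pos = content.find(needle);
    if (pos == std::wstring::npos) return false;
    out.start = static_cast<unsigned int>(pos);
    out.end = static_cast<unsigned int>(pos + needle.size());
    return true;
}
```

Usage: `StyleRange r; if (findStyleRange(content, L"BOLD", r)) builder->SetBold(r.start, r.end);`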

### Message with Link

```cpp
void sendMessageWithLink() {
    if (!g_chatController) return;
    
    IChatMsgInfoBuilder* builder = g_chatController->GetChatMessageBuilder();
    if (!builder) return;
    
    builder->Clear();  // Reset any state from a previous message
    
    // Set content with link text
    const wchar_t* content = L"Check out this website for more info";
    builder->SetContent(content);
    builder->SetReceiver(0);
    builder->SetMessageType(SDKChatMessageType_To_All);
    
    // Create link attributes
    InsertLinkAttrs linkAttrs;
    linkAttrs.insertLinkUrl = L"https://zoom.us";
    
    // Apply link to "this website" (positions 10-21)
    builder->SetInsertLink(linkAttrs, 10, 22);
    
    IChatMsgInfo* msgInfo = builder->Build();
    if (msgInfo) {
        g_chatController->SendChatMsgTo(msgInfo);
    }
}
```
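
When the message text is not known in advance, the link ranges have to be computed. A rough sketch that treats any `https://` run up to the next whitespace as a URL and trims trailing punctuation; it is a heuristic, not a full URL parser, and it assumes an exclusive `end` position. `LinkSpan` and `findHttpsLinks` are hypothetical names.

```cpp
#include <string>
#include <vector>

// Hypothetical record of one URL and its half-open range [start, end).
struct LinkSpan {
    std::wstring url;
    unsigned int start;
    unsigned int end;  // Assumption: exclusive end position
};

std::vector<LinkSpan> findHttpsLinks(const std::wstring& text) {
    const std::wstring scheme = L"https://";
    const std::wstring trailing = L".,;:!?)";
    std::vector<LinkSpan> spans;

    std::wstring::size_type pos = text.find(scheme);
    while (pos != std::wstring::npos) {
        // The candidate URL runs until whitespace or the end of the text.
        std::wstring::size_type end = text.find_first_of(L" \t\r\n", pos);
        if (end == std::wstring::npos) end = text.size();

        // Drop sentence punctuation that follows the URL.
        const std::wstring::size_type minEnd = pos + scheme.size();
        while (end > minEnd && trailing.find(text[end - 1]) != std::wstring::npos) {
            --end;
        }

        // Skip a bare scheme with nothing after it.
        if (end > minEnd) {
            spans.push_back({text.substr(pos, end - pos),
                             static_cast<unsigned int>(pos),
                             static_cast<unsigned int>(end)});
        }
        pos = text.find(scheme, end);
    }
    return spans;
}
```

For each span, set `linkAttrs.insertLinkUrl = span.url.c_str()` and call `SetInsertLink(linkAttrs, span.start, span.end)`. Keeping the vector alive until `Build()` returns avoids relying on when the SDK copies the string.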

### Threaded Reply

```cpp
void sendThreadedReply(const wchar_t* threadId, const wchar_t* message) {
    if (!g_chatController) return;
    
    IChatMsgInfoBuilder* builder = g_chatController->GetChatMessageBuilder();
    if (!builder) return;
    
    builder->Clear();  // Reset any state from a previous message
    builder->SetContent(message);
    builder->SetReceiver(0);
    builder->SetMessageType(SDKChatMessageType_To_All);
    builder->SetThreadId(threadId);  // Reply to existing thread
    
    IChatMsgInfo* msgInfo = builder->Build();
    if (msgInfo) {
        g_chatController->SendChatMsgTo(msgInfo);
    }
}
```
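
`sendThreadedReply()` needs a thread ID, which arrives earlier through `IChatMsgInfo::GetThreadID()`. One way to bridge the two is to remember the latest thread ID per sender. A minimal sketch that copies the ID string; `ThreadTracker` is a hypothetical class.

```cpp
#include <string>
#include <unordered_map>

// Hypothetical store of the most recent thread ID seen from each sender.
class ThreadTracker {
public:
    // Call from onChatMsgNotification. Null or empty IDs are ignored.
    void remember(unsigned int senderId, const wchar_t* threadId) {
        if (threadId && threadId[0] != L'\0') {
            latest_[senderId] = threadId;
        }
    }

    // Copies the sender's latest thread ID into `out`; false if none is known.
    bool lookup(unsigned int senderId, std::wstring& out) const {
        const auto it = latest_.find(senderId);
        if (it == latest_.end()) return false;
        out = it->second;
        return true;
    }

private:
    std::unordered_map<unsigned int, std::wstring> latest_;
};
```

If `lookup()` succeeds, call `sendThreadedReply(id.c_str(), text)`; otherwise fall back to `sendMessageToAll(text)`.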

## Complete Integration Example

```cpp
void onInMeeting(IMeetingService* meetingService) {
    // Initialize chat when in meeting
    initializeChat(meetingService);
    
    // Send a greeting
    sendMessageToAll(L"Hello everyone! Bot has joined the meeting.");
}

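// Call onInMeeting() from your meeting status callback.
// MeetingServiceEventListener (your IMeetingServiceEvent implementation) and
// g_meetingService are defined by your application.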
void MeetingServiceEventListener::onMeetingStatusChanged(
    MeetingStatus status,
    int iResult
) {
    if (status == MEETING_STATUS_INMEETING) {
        onInMeeting(g_meetingService);
    }
}
```
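
If the in-meeting status can be reported more than once for the same meeting (an assumption, e.g. after a reconnect), the callback would repeat the greeting. A small guard can limit it to once per meeting. `StatusKind` and `GreetingGate` are hypothetical stand-ins; map your `MeetingStatus` values onto them.

```cpp
// Hypothetical stand-in for the MeetingStatus values this logic cares about.
enum class StatusKind { InMeeting, Ended, Other };

// Hypothetical guard that allows one greeting per meeting.
class GreetingGate {
public:
    // Returns true only for the first InMeeting status since the last Ended.
    bool shouldGreet(StatusKind status) {
        if (status == StatusKind::Ended) {
            greeted_ = false;  // Re-arm for the next meeting
            return false;
        }
        // Assumption: InMeeting may be reported again within the same meeting.
        if (status == StatusKind::InMeeting && !greeted_) {
            greeted_ = true;
            return true;
        }
        return false;
    }

private:
    bool greeted_ = false;
};
```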

## IChatMsgInfoBuilder Methods Reference

| Method | Description |
|--------|-------------|
| `SetContent(const zchar_t*)` | Set message text content |
| `SetReceiver(unsigned int)` | Set recipient (0 = everyone) |
| `SetMessageType(SDKChatMessageType)` | Set message type (all, individual, waiting room) |
| `SetThreadId(const zchar_t*)` | Set thread ID for replies |
| `SetBold(start, end)` | Apply bold style |
| `SetItalic(start, end)` | Apply italic style |
| `SetUnderline(start, end)` | Apply underline style |
| `SetStrikethrough(start, end)` | Apply strikethrough style |
| `SetFontColor(FontColorAttrs, start, end)` | Set font color |
| `SetBackgroundColor(BackgroundColorAttrs, start, end)` | Set background color |
| `SetFontSize(FontSizeAttrs, start, end)` | Set font size |
| `SetInsertLink(InsertLinkAttrs, start, end)` | Insert hyperlink |
| `SetBulletedList(start, end)` | Apply bulleted list style |
| `SetNumberedList(start, end)` | Apply numbered list style |
| `SetQuotePosition(start, end)` | Apply quote style |
| `SetParagraph(ParagraphAttrs, start, end)` | Set paragraph style (H1, H2, H3) |
| `ClearStyles()` | Clear all styles |
| `Clear()` | Clear all properties |
| `Build()` | Build the `IChatMsgInfo` object |
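
The style methods all take `(start, end)` positions into the plain content, so text authored with inline markers has to be split into content plus ranges. A minimal sketch for a hypothetical `**bold**` markup (not an SDK feature), assuming an exclusive `end` position. `ParsedText` and `parseBoldMarkup` are hypothetical names.

```cpp
#include <string>
#include <utility>
#include <vector>

// Hypothetical result: marker-free text plus [start, end) bold ranges into it.
struct ParsedText {
    std::wstring content;
    std::vector<std::pair<unsigned int, unsigned int>> bold;
};

ParsedText parseBoldMarkup(const std::wstring& in) {
    const std::wstring::size_type npos = std::wstring::npos;
    ParsedText out;
    std::wstring::size_type pos = 0;

    while (true) {
        const auto open = in.find(L"**", pos);
        const auto close = (open == npos) ? npos : in.find(L"**", open + 2);
        if (close == npos) {
            out.content += in.substr(pos);  // No complete pair left: keep text as-is
            break;
        }
        out.content += in.substr(pos, open - pos);

        // Positions are measured in the output string, after markers are removed.
        const auto start = static_cast<unsigned int>(out.content.size());
        out.content += in.substr(open + 2, close - open - 2);
        const auto end = static_cast<unsigned int>(out.content.size());  // Assumed exclusive
        if (end > start) out.bold.emplace_back(start, end);

        pos = close + 2;
    }
    return out;
}
```

Pass `content.c_str()` to `SetContent()`, then call `SetBold(range.first, range.second)` for each range.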

## Chat Message Types

```cpp
enum SDKChatMessageType {
    SDKChatMessageType_To_None,              // Invalid
    SDKChatMessageType_To_All,               // To everyone
    SDKChatMessageType_To_Individual,        // Private message
    SDKChatMessageType_To_Individual_Panelist,  // Webinar panelist
    SDKChatMessageType_To_WaitingRoomUsers   // To waiting room
};
```

## Error Handling

```cpp
SDKError err = g_chatController->SendChatMsgTo(msgInfo);
switch (err) {
    case SDKERR_SUCCESS:
        std::cout << "Message sent" << std::endl;
        break;
    case SDKERR_INVALID_PARAMETER:
        std::cerr << "Invalid message parameters" << std::endl;
        break;
    case SDKERR_NO_PERMISSION:
        std::cerr << "No permission to send chat" << std::endl;
        break;
    case SDKERR_WRONG_USAGE:
        std::cerr << "Chat not available (not in meeting?)" << std::endl;
        break;
    default:
        std::cerr << "Failed to send: " << err << std::endl;
}
```
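
Some of these failures depend on meeting state and may clear up later, while an invalid message will fail every time. A sketch of one possible policy, assuming "no permission" and "wrong usage" are worth retrying and all other errors are not. `SendResult` and `Outbox` are hypothetical; map `SDKError` values onto `SendResult` in the sender callback.

```cpp
#include <cstddef>
#include <deque>
#include <functional>
#include <string>
#include <utility>

// Hypothetical stand-in for the SDKError cases handled when sending.
enum class SendResult { Success, InvalidParameter, NoPermission, WrongUsage, Other };

// Hypothetical queue of messages waiting to be sent, in order.
class Outbox {
public:
    using Sender = std::function<SendResult(const std::wstring&)>;

    void enqueue(std::wstring message) { pending_.push_back(std::move(message)); }

    // Sends queued messages and returns how many succeeded.
    std::size_t flush(const Sender& send) {
        std::size_t sent = 0;
        while (!pending_.empty()) {
            const SendResult r = send(pending_.front());
            // Assumption: these depend on meeting state, so keep the message and stop.
            if (r == SendResult::NoPermission || r == SendResult::WrongUsage) break;
            if (r == SendResult::Success) ++sent;
            pending_.pop_front();  // Sent, or failed in a way a retry will not fix
        }
        return sent;
    }

    std::size_t size() const { return pending_.size(); }

private:
    std::deque<std::wstring> pending_;
};
```

Calling `flush()` again from `onChatStatusChangedNotification` or on entering the meeting retries held messages. Stopping at the first held message preserves order, at the cost of delaying everything queued behind it.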

## Common Pitfalls

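1. **Chat controller unavailable**: Initialize and use chat only after the meeting status reaches `MEETING_STATUS_INMEETING`
2. **Position indexing**: Style positions are 0-indexed character positions, not byte positions; the examples in this guide pass `end` as one past the last styled character
3. **Unicode support**: Use `wchar_t*` and `std::wstring` for message text so non-ASCII characters are preserved
4. **Builder reuse**: The builder can be reused, but call `Clear()` between messages so earlier styles, receivers, or thread IDs do not carry over
5. **Thread ID**: When replying to a thread, get the thread ID from `IChatMsgInfo::GetThreadID()` and pass it to `SetThreadId()`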
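
The position and Unicode pitfalls combine when message text starts out as UTF-8: an offset found in the `std::string` is a byte position and will not match the wide string. A minimal sketch of the conversion to an offset in the wide string, in UTF-16 code units (the unit of `wchar_t` on Windows), for valid UTF-8 input. `utf16Offset` is a hypothetical helper.

```cpp
#include <algorithm>
#include <cstddef>
#include <string>

// Hypothetical helper: converts a UTF-8 byte offset (on a character boundary)
// to the matching UTF-16 code-unit offset.
unsigned int utf16Offset(const std::string& utf8, std::size_t byteOffset) {
    const std::size_t limit = std::min(byteOffset, utf8.size());
    unsigned int units = 0;
    for (std::size_t i = 0; i < limit; ++i) {
        const unsigned char b = static_cast<unsigned char>(utf8[i]);
        if ((b & 0xC0) == 0x80) continue;  // Continuation byte: already counted
        // 4-byte sequences (e.g. most emoji) need a surrogate pair in UTF-16.
        units += (b >= 0xF0) ? 2u : 1u;
    }
    return units;
}
```

In `café BOLD`, the `B` is at byte 6 in UTF-8 but at position 5 in UTF-16, because `é` takes two bytes and one code unit. If `<windows.h>` is included without `NOMINMAX`, write `(std::min)(...)` to avoid the `min` macro.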
