# Custom UI Video Rendering — Complete Working Example

> **Skill**: Zoom Meeting SDK (Windows)  
> **Category**: Examples  
> **Prerequisite**: [Custom UI Architecture](../concepts/custom-ui-architecture.md), [Authentication Pattern](authentication-pattern.md)

## Overview

This example shows how to create a Custom UI meeting app that:
1. Creates its own Win32 window
2. Uses `ICustomizedVideoContainer` for SDK-rendered video
3. Shows an active speaker element (auto-follows who's talking)
4. Shows gallery elements for each participant
5. Handles screen sharing via `ICustomizedShareRender`

## Flow

```
InitSDK (with ENABLE_CUSTOMIZED_UI_FLAG)
  -> AuthSDK (JWT)
    -> JoinMeeting
      -> OnConnecting: Create window + CustomUIMgr + VideoContainer
        -> OnInMeeting: Create video elements + subscribe to participants
          -> Message loop (window events + SDK callbacks)
            -> OnEnded: Destroy everything
```
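
The flow above can be sketched as a small status dispatcher. This is a minimal sketch, not SDK code: `MeetingPhase` and `CustomUiLifecycle` are hypothetical names, and the class records step names where a real app would call the SDK. Each step is guarded so it runs only once per meeting.

```cpp
#include <string>
#include <vector>

// Hypothetical stand-in for the three meeting statuses this example reacts to.
enum class MeetingPhase { Connecting, InMeeting, Ended };

// Hypothetical dispatcher: records each step instead of calling the SDK.
class CustomUiLifecycle {
public:
    void OnPhase(MeetingPhase phase) {
        switch (phase) {
        case MeetingPhase::Connecting:
            // Build the container only once.
            if (!containerReady_) {
                steps.push_back("create window + manager + container");
                containerReady_ = true;
            }
            break;
        case MeetingPhase::InMeeting:
            // Elements live inside the container, so it must already exist.
            if (containerReady_ && !elementsReady_) {
                steps.push_back("create elements + subscribe");
                elementsReady_ = true;
            }
            break;
        case MeetingPhase::Ended:
            // Tear down only if something was built, then reset for the next meeting.
            if (containerReady_) {
                steps.push_back("destroy everything");
            }
            containerReady_ = false;
            elementsReady_ = false;
            break;
        }
    }

    std::vector<std::string> steps;  // Steps taken so far, in order

private:
    bool containerReady_ = false;
    bool elementsReady_ = false;
};
```

In a real app, `onMeetingStatusChanged` would map the SDK status to a phase, and each `push_back` would become the code from the matching step.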

## Step 1: Enable Custom UI in InitParam

```cpp
#include <iostream>

InitParam initParam;
initParam.strWebDomain = L"https://zoom.us";
initParam.emLanguageID = LANGUAGE_English;
initParam.enableLogByDefault = true;

// CRITICAL: this flag is what switches the SDK into Custom UI mode
initParam.obConfigOpts.optionalFeatures = ENABLE_CUSTOMIZED_UI_FLAG;

SDKError err = InitSDK(initParam);
if (err != SDKERR_SUCCESS) {
    std::cout << "ERROR: InitSDK returned " << err << std::endl;
}
```

## Step 2: Create the Custom UI Manager (on CONNECTING)

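When `onMeetingStatusChanged` fires with `MEETING_STATUS_CONNECTING`, create your window, the Custom UI manager, and the video container. This snippet assumes `hMyWindow` already holds your window handle and that the two listener objects are already defined: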

```cpp
#include <iostream>
#include <customized_ui/zoom_customized_ui.h>
#include <customized_ui/customized_ui_mgr.h>
#include <customized_ui/customized_video_container.h>
#include <customized_ui/customized_share_render.h>

// Keep these at file or class scope: later steps reuse them
ICustomizedUIMgr* pCustomUIMgr = nullptr;
ICustomizedVideoContainer* pVideoContainer = nullptr;

// Inside the MEETING_STATUS_CONNECTING handler:

// Create the manager (global SDK function)
SDKError err = CreateCustomizedUIMgr(&pCustomUIMgr);
if (err != SDKERR_SUCCESS || !pCustomUIMgr) {
    std::cout << "ERROR: CreateCustomizedUIMgr returned " << err << std::endl;
    return;
}

// Optional: check license (log a warning, don't abort)
err = pCustomUIMgr->HasLicense();
if (err != SDKERR_SUCCESS) {
    std::cout << "WARNING: HasLicense returned " << err << std::endl;
}

// Register for destroy notifications
pCustomUIMgr->SetEvent(&myUIMgrEventListener);

// Create a video container that fills your Win32 window's client area
RECT rc;
::GetClientRect(hMyWindow, &rc);
err = pCustomUIMgr->CreateVideoContainer(&pVideoContainer, hMyWindow, rc);
if (err != SDKERR_SUCCESS || !pVideoContainer) {
    std::cout << "ERROR: CreateVideoContainer returned " << err << std::endl;
    return;
}

pVideoContainer->SetEvent(&myVideoContainerEventListener);
pVideoContainer->Show();
pVideoContainer->SetBkColor(RGB(30, 30, 30)); // Dark background
```

## Step 3: Create Video Elements (on IN_MEETING)

When `onMeetingStatusChanged` fires with `MEETING_STATUS_INMEETING`, create one active speaker element and one normal element per gallery participant.

### Active Speaker Element (auto-follows current speaker)

```cpp
IVideoRenderElement* pElement = nullptr;
err = pVideoContainer->CreateVideoElement(&pElement, VideoRenderElement_ACTIVE);

IActiveVideoRenderElement* pActive = dynamic_cast<IActiveVideoRenderElement*>(pElement);
RECT activeRect = { 0, 0, windowWidth, (int)(windowHeight * 0.7) };
pActive->SetPos(activeRect);
pActive->Show();
pActive->Start();  // Begin auto-tracking active speaker
```

### Normal Elements (specific participants)

```cpp
IMeetingParticipantsController* pParticipants =
    pMeetingService->GetMeetingParticipantsController();
IList<unsigned int>* pUserList = pParticipants->GetParticipantsList();

for (int i = 0; i < pUserList->GetCount() && i < MAX_GALLERY; i++) {
    unsigned int userId = pUserList->GetItem(i);

    IVideoRenderElement* pNormElement = nullptr;
    err = pVideoContainer->CreateVideoElement(&pNormElement, VideoRenderElement_NORMAL);

    INormalVideoRenderElement* pNormal =
        dynamic_cast<INormalVideoRenderElement*>(pNormElement);

    pNormal->Subscribe(userId);
    pNormal->SetResolution(VideoRenderResolution_360p);
    pNormal->Show();

    // Position in gallery strip
    int elemWidth = windowWidth / galleryCount;
    RECT r = { i * elemWidth, galleryTop, (i+1) * elemWidth, windowHeight };
    pNormal->SetPos(r);
}
```
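
The loop above runs once, so it only covers participants present at that moment. One way to keep the strip current is to compare the subscribed user IDs with a fresh participant list. This is a minimal sketch, assuming both lists have been copied into `std::vector`s without duplicates; `GalleryDiff` and `DiffGallery` are hypothetical names, not SDK types.

```cpp
#include <algorithm>
#include <cstddef>
#include <vector>

// Hypothetical result type: which tiles to create and which to drop.
struct GalleryDiff {
    std::vector<unsigned int> toAdd;
    std::vector<unsigned int> toRemove;
};

// Hypothetical helper. Assumes neither input contains duplicate IDs.
GalleryDiff DiffGallery(const std::vector<unsigned int>& shown,
                        const std::vector<unsigned int>& participants,
                        std::size_t maxGallery) {
    auto contains = [](const std::vector<unsigned int>& ids, unsigned int id) {
        return std::find(ids.begin(), ids.end(), id) != ids.end();
    };

    GalleryDiff diff;

    // Users who have a tile but are no longer in the meeting.
    for (unsigned int id : shown) {
        if (!contains(participants, id)) diff.toRemove.push_back(id);
    }

    // Fill the free slots with users who do not have a tile yet.
    const std::size_t kept = shown.size() - diff.toRemove.size();
    for (unsigned int id : participants) {
        if (kept + diff.toAdd.size() >= maxGallery) break;
        if (!contains(shown, id)) diff.toAdd.push_back(id);
    }
    return diff;
}
```

With `shown = {1, 2, 3}`, `participants = {1, 3, 4, 5, 6}`, and a cap of 4, the diff removes user 2 and adds users 4 and 5. Tiles for users 1 and 3 keep their existing subscriptions.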

## Step 4: Handle Layout

Call a single layout function from both `onLayoutNotification` and your `WM_SIZE` handler to reposition the elements:

```cpp
void LayoutVideoElements() {
    RECT clientRect;
    ::GetClientRect(hMyWindow, &clientRect);
    int totalWidth = clientRect.right - clientRect.left;
    int totalHeight = clientRect.bottom - clientRect.top;

    // Resize container to fill window
    pVideoContainer->Resize(clientRect);

    if (galleryElements.empty()) {
        // Active speaker only — full window
        RECT activeRect = { 0, 0, totalWidth, totalHeight };
        pActiveElement->SetPos(activeRect);
    } else {
        // Active speaker: top 70%, gallery: bottom 30%
        int activeHeight = (int)(totalHeight * 0.7);
        RECT activeRect = { 0, 0, totalWidth, activeHeight };
        pActiveElement->SetPos(activeRect);

        int elemWidth = totalWidth / (int)galleryElements.size();
        for (int i = 0; i < galleryElements.size(); i++) {
            RECT r = { i * elemWidth, activeHeight, (i+1) * elemWidth, totalHeight };
            galleryElements[i]->SetPos(r);
        }
    }
}
```
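
Because `elemWidth` uses integer division, the strip can stop short of the right edge: three tiles in a 1000-pixel window end at 999. The sketch below shows one way to avoid that by computing each tile edge from the full width, with the arithmetic kept separate from the SDK calls. `Rect`, `Layout`, and `ComputeLayout` are hypothetical names; `Rect` stands in for the Win32 `RECT`.

```cpp
#include <vector>

// Hypothetical stand-in for the Win32 RECT.
struct Rect { int left, top, right, bottom; };

// Hypothetical result: one rect for the active speaker, one per gallery tile.
struct Layout {
    Rect active;
    std::vector<Rect> gallery;
};

// Hypothetical helper using the same 70/30 split, in integer arithmetic.
Layout ComputeLayout(int width, int height, int galleryCount) {
    Layout layout{};
    if (galleryCount <= 0) {
        // No gallery: the active speaker takes the whole area.
        layout.active = { 0, 0, width, height };
        return layout;
    }

    const int activeHeight = height * 7 / 10;
    layout.active = { 0, 0, width, activeHeight };

    for (int i = 0; i < galleryCount; i++) {
        // Multiply before dividing so the last edge lands exactly on `width`.
        const int left = i * width / galleryCount;
        const int right = (i + 1) * width / galleryCount;
        layout.gallery.push_back({ left, activeHeight, right, height });
    }
    return layout;
}
```

For a 1000 x 600 area with three tiles, the split falls at y = 420 and the tile edges fall at x = 0, 333, 666, and 1000.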

## Step 5: Handle Screen Sharing

```cpp
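// Keep at file or class scope: the listener and Cleanup() both use it
ICustomizedShareRender* pShareRender = nullptr;

// Create share render (hidden until someone shares)
RECT rc;
::GetClientRect(hMyWindow, &rc);
SDKError err = pCustomUIMgr->CreateShareRender(&pShareRender, hMyWindow, rc);
if (err != SDKERR_SUCCESS || !pShareRender) return;
pShareRender->SetEvent(&myShareEventListener);
pShareRender->Hide();

// In ShareRenderEventListener:
void onSharingSourceNotification(unsigned int nShareSourceID) {
    if (!pShareRender) return;

    if (nShareSourceID > 0) {
        // Point the render at the new source, then reveal it
        pShareRender->SetShareSourceID(nShareSourceID);
        pShareRender->SetViewMode(CSM_FULLFILL);
        pShareRender->Show();
    } else {
        // A source ID of 0 is treated as "nobody is sharing"
        pShareRender->Hide();
    }
}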
```

## Step 6: Cleanup (on meeting end)

```cpp
void Cleanup() {
    if (pVideoContainer) {
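        pVideoContainer->DestroyAllVideoElement();
        // Drop the now-dangling element pointers so layout code cannot use them
        pActiveElement = nullptr;
        galleryElements.clear();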
        pCustomUIMgr->DestroyVideoContainer(pVideoContainer);
        pVideoContainer = nullptr;
    }
    if (pShareRender) {
        pCustomUIMgr->DestroyShareRender(pShareRender);
        pShareRender = nullptr;
    }
    if (pCustomUIMgr) {
        DestroyCustomizedUIMgr(pCustomUIMgr);
        pCustomUIMgr = nullptr;
    }
    if (hMyWindow) {
        DestroyWindow(hMyWindow);
        hMyWindow = nullptr;
    }
}
```
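
The order in `Cleanup()` for elements, container, manager, and window is the reverse of their creation order. One way to enforce that is to register a teardown step right after each successful create call and run the steps last-in, first-out. This is a minimal sketch: `TeardownStack` and `DemoTeardownOrder` are hypothetical names, and the demo logs names where a real app would call the destroy functions.

```cpp
#include <functional>
#include <string>
#include <utility>
#include <vector>

// Hypothetical helper: runs registered steps in reverse order, each one once.
class TeardownStack {
public:
    TeardownStack() = default;
    TeardownStack(const TeardownStack&) = delete;
    TeardownStack& operator=(const TeardownStack&) = delete;
    ~TeardownStack() { Run(); }

    void Push(std::function<void()> step) { steps_.push_back(std::move(step)); }

    void Run() {
        while (!steps_.empty()) {
            // Pop before calling so a step can never run twice.
            std::function<void()> step = std::move(steps_.back());
            steps_.pop_back();
            step();
        }
    }

private:
    std::vector<std::function<void()>> steps_;
};

// Hypothetical demo: registers steps in creation order, returns teardown order.
std::vector<std::string> DemoTeardownOrder() {
    std::vector<std::string> log;
    TeardownStack teardown;
    for (const char* name : { "window", "manager", "container", "elements" }) {
        teardown.Push([&log, name] { log.push_back(name); });
    }
    teardown.Run();
    return log;  // elements, container, manager, window
}
```

If setup fails partway, only the objects that were actually created get destroyed. Calling `Run()` explicitly on meeting end keeps the timing under your control rather than leaving it to the destructor.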

## Complete Event Listener Implementations

See [Interface Methods Reference](../references/interface-methods.md) for the full list of required virtual methods for:
- `ICustomizedUIMgrEvent` (3 methods)
- `ICustomizedVideoContainerEvent` (6 methods)
- `ICustomizedShareRenderEvent` (3 methods)

## Required SDK Headers

```cpp
#include <windows.h>
#include <cstdint>
#include <iostream>                                    // std::cout logging
#include <vector>                                      // galleryElements
#include <zoom_sdk.h>
#include <customized_ui/zoom_customized_ui.h>          // CreateCustomizedUIMgr()
#include <customized_ui/customized_ui_mgr.h>           // ICustomizedUIMgr, ICustomizedUIMgrEvent
#include <customized_ui/customized_video_container.h>  // ICustomizedVideoContainer, elements
#include <customized_ui/customized_share_render.h>     // ICustomizedShareRender
#include <meeting_service_interface.h>
// Include the audio header before the participants header
#include <meeting_service_components/meeting_audio_interface.h>
#include <meeting_service_components/meeting_participants_ctrl_interface.h>

using namespace ZOOM_SDK_NAMESPACE;                    // Snippets use unqualified SDK names
```

## Key Gotchas

1. **Create Custom UI on CONNECTING, not IN_MEETING**: the SDK needs the video container ready before it starts rendering
2. **The active element needs `Start()`**: `Show()` alone does not begin active speaker tracking
3. **Normal elements need `Subscribe(userId)`**: without it they show nothing
4. **`SetPos()` coordinates are relative to the container**, not to the screen or the parent window
5. **`Resize()` the container when the window resizes**: otherwise the D3D surface won't match the window
6. **Destroy order matters**: elements first, then the container, then the manager
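
Gotcha 4 is easy to miss in this example because the container fills the whole client area, so container and parent coordinates coincide. They differ once the container is offset, for example to leave room for a sidebar. This is a minimal sketch of the conversion, assuming both rectangles are given in the parent window's client coordinates; `Rect` (standing in for the Win32 `RECT`) and `ToContainerCoords` are hypothetical names.

```cpp
// Hypothetical stand-in for the Win32 RECT.
struct Rect { int left, top, right, bottom; };

// Hypothetical helper. Assumes both inputs use parent client coordinates.
// Subtracting the container's origin gives container-relative coordinates.
Rect ToContainerCoords(const Rect& inParent, const Rect& container) {
    return {
        inParent.left - container.left,
        inParent.top - container.top,
        inParent.right - container.left,
        inParent.bottom - container.top,
    };
}
```

With the container at `{200, 0, 1200, 600}`, a tile at `{200, 420, 533, 600}` in the parent becomes `{0, 420, 333, 600}`, which is the rectangle to pass to `SetPos()`.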

---

**See also:**
- [Custom UI Architecture](../concepts/custom-ui-architecture.md) — How rendering works internally
- [Two Approaches: SDK-Rendered vs Self-Rendered](../concepts/custom-ui-vs-raw-data.md)
- [Raw Video Capture](raw-video-capture.md) — For self-rendered approach
