# Local Recording

## Overview

The Meeting SDK provides local recording through `IMeetingRecordingController`. Local recording saves meeting video and audio to the local disk as MP4 files. It differs from:

- **Cloud Recording** - Saved to Zoom's cloud storage
- **Raw Recording** - Direct access to raw frames (see [raw-video-capture.md](raw-video-capture.md))

## Architecture

```
IMeetingService
    └── GetMeetingRecordingController() → IMeetingRecordingController
                                              ├── SetEvent(IMeetingRecordingCtrlEvent*)
                                              ├── CanStartRecording(bool, unsigned int)
                                              ├── StartRecording(time_t&)
                                              ├── StopRecording()
                                              ├── RequestLocalRecordingPrivilege()
                                              └── IsSupportLocalRecording()
```

## Required Headers

```cpp
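#include <windows.h>
#include <meeting_service_interface.h>
#include <meeting_service_components/meeting_recording_interface.h>
#include <meeting_service_components/meeting_participants_ctrl_interface.h>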
```

## Step 1: Implement the Recording Event Listener

```cpp
// MeetingRecordingCtrlEventListener.h
#pragma once
#include <meeting_service_components/meeting_recording_interface.h>
#include <functional>

class MeetingRecordingCtrlEventListener 
    : public ZOOMSDK::IMeetingRecordingCtrlEvent {
public:
    using PermissionCallback = std::function<void()>;
    
    MeetingRecordingCtrlEventListener(PermissionCallback onPermissionGranted = nullptr);
    virtual ~MeetingRecordingCtrlEventListener() = default;

    // Local recording status changes
    virtual void onRecordingStatus(ZOOMSDK::RecordingStatus status) override;

    // Cloud recording status changes
    virtual void onCloudRecordingStatus(ZOOMSDK::RecordingStatus status) override;

    // Recording privilege changed (can now record or lost privilege)
    virtual void onRecordPrivilegeChanged(bool bCanRec) override;

    // Result of RequestLocalRecordingPrivilege()
    virtual void onLocalRecordingPrivilegeRequestStatus(
        ZOOMSDK::RequestLocalRecordingStatus status
    ) override;

    // Cloud recording permission request response
    virtual void onRequestCloudRecordingResponse(
        ZOOMSDK::RequestStartCloudRecordingStatus status
    ) override;

    // Host received a recording privilege request
    virtual void onLocalRecordingPrivilegeRequested(
        ZOOMSDK::IRequestLocalRecordingPrivilegeHandler* handler
    ) override;

    // Host received a cloud recording request
    virtual void onStartCloudRecordingRequested(
        ZOOMSDK::IRequestStartCloudRecordingHandler* handler
    ) override;

    // MP4 conversion completed
    virtual void onRecording2MP4Done(
        bool bsuccess,
        int iResult,
        const zchar_t* szPath
    ) override;

    // MP4 conversion progress
    virtual void onRecording2MP4Processing(int iPercentage) override;

    // Custom UI recording layout callback
    virtual void onCustomizedLocalRecordingSourceNotification(
        ZOOMSDK::ICustomizedLocalRecordingLayoutHelper* layout_helper
    ) override;

    // Cloud storage full warning
    virtual void onCloudRecordingStorageFull(time_t gracePeriodDate) override;

    // Smart recording request
    virtual void onEnableAndStartSmartRecordingRequested(
        ZOOMSDK::IRequestEnableAndStartSmartRecordingHandler* handler
    ) override;

    // Smart recording enable action
    virtual void onSmartRecordingEnableActionCallback(
        ZOOMSDK::ISmartRecordingEnableActionHandler* handler
    ) override;

private:
    PermissionCallback m_onPermissionGranted;
};
```

```cpp
// MeetingRecordingCtrlEventListener.cpp
#include "MeetingRecordingCtrlEventListener.h"
#include <iostream>

using namespace ZOOMSDK;

MeetingRecordingCtrlEventListener::MeetingRecordingCtrlEventListener(
    PermissionCallback onPermissionGranted
) : m_onPermissionGranted(onPermissionGranted) {}

void MeetingRecordingCtrlEventListener::onRecordingStatus(RecordingStatus status) {
    switch (status) {
        case Recording_Start:
            std::cout << "Recording started" << std::endl;
            break;
        case Recording_Stop:
            std::cout << "Recording stopped" << std::endl;
            break;
        case Recording_Pause:
            std::cout << "Recording paused" << std::endl;
            break;
        case Recording_Connecting:
            std::cout << "Recording connecting..." << std::endl;
            break;
        case Recording_DiskFull:
            std::cerr << "Recording stopped - disk full!" << std::endl;
            break;
        default:
            std::cout << "Recording status: " << status << std::endl;
    }
}

void MeetingRecordingCtrlEventListener::onCloudRecordingStatus(RecordingStatus status) {
    std::cout << "Cloud recording status: " << status << std::endl;
}

void MeetingRecordingCtrlEventListener::onRecordPrivilegeChanged(bool bCanRec) {
    std::cout << "Recording privilege: " << (bCanRec ? "GRANTED" : "REVOKED") << std::endl;
    if (bCanRec && m_onPermissionGranted) {
        m_onPermissionGranted();
    }
}

void MeetingRecordingCtrlEventListener::onLocalRecordingPrivilegeRequestStatus(
    RequestLocalRecordingStatus status
) {
    switch (status) {
        case LocalRecordingRequestStatus_Granted:
            std::cout << "Recording privilege request: GRANTED" << std::endl;
            break;
        case LocalRecordingRequestStatus_Denied:
            std::cout << "Recording privilege request: DENIED" << std::endl;
            break;
        case LocalRecordingRequestStatus_Timeout:
            std::cout << "Recording privilege request: TIMEOUT" << std::endl;
            break;
        default:
            std::cout << "Recording privilege request status: " << status << std::endl;
    }
}

void MeetingRecordingCtrlEventListener::onRequestCloudRecordingResponse(
    RequestStartCloudRecordingStatus status
) {
    std::cout << "Cloud recording request response: " << status << std::endl;
}

void MeetingRecordingCtrlEventListener::onLocalRecordingPrivilegeRequested(
    IRequestLocalRecordingPrivilegeHandler* handler
) {
    if (handler) {
        std::cout << "Recording privilege requested by user: " 
                  << handler->GetRequesterId() << std::endl;
        
        // Auto-approve (or implement your logic)
        // handler->GrantLocalRecordingPrivilege();
        // handler->DenyLocalRecordingPrivilege();
    }
}

void MeetingRecordingCtrlEventListener::onStartCloudRecordingRequested(
    IRequestStartCloudRecordingHandler* handler
) {
    std::cout << "Cloud recording start requested" << std::endl;
}

void MeetingRecordingCtrlEventListener::onRecording2MP4Done(
    bool bsuccess,
    int iResult,
    const zchar_t* szPath
) {
    if (bsuccess) {
        std::wcout << L"Recording saved to: " << szPath << std::endl;
    } else {
        std::cerr << "Recording conversion failed with error: " << iResult << std::endl;
    }
}

void MeetingRecordingCtrlEventListener::onRecording2MP4Processing(int iPercentage) {
    std::cout << "Converting to MP4: " << iPercentage << "%" << std::endl;
}

void MeetingRecordingCtrlEventListener::onCustomizedLocalRecordingSourceNotification(
    ICustomizedLocalRecordingLayoutHelper* layout_helper
) {
    // Used for custom UI recording layout
}

void MeetingRecordingCtrlEventListener::onCloudRecordingStorageFull(time_t gracePeriodDate) {
    std::cerr << "Cloud recording storage full!" << std::endl;
}

void MeetingRecordingCtrlEventListener::onEnableAndStartSmartRecordingRequested(
    IRequestEnableAndStartSmartRecordingHandler* handler
) {
    // Smart recording feature request
}

void MeetingRecordingCtrlEventListener::onSmartRecordingEnableActionCallback(
    ISmartRecordingEnableActionHandler* handler
) {
    // Smart recording enable action
}
```
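
The listener above only logs the MP4 result, but most apps need to act on it (upload, move, retry). A minimal sketch of forwarding the result to application code follows. `ConversionResult` and `ConversionNotifier` are hypothetical helpers, not SDK types. The sketch assumes `zchar_t` is `wchar_t` on Windows and copies the `szPath` string.

```cpp
#include <functional>
#include <string>
#include <utility>

// Hypothetical: an owned copy of the onRecording2MP4Done() arguments
struct ConversionResult {
    bool success = false;
    int resultCode = 0;
    std::wstring path;
};

// Hypothetical: hands the conversion result to application code
class ConversionNotifier {
public:
    using Handler = std::function<void(const ConversionResult&)>;

    explicit ConversionNotifier(Handler handler) : m_handler(std::move(handler)) {}

    // Mirrors onRecording2MP4Done(); assumes zchar_t is wchar_t
    void notify(bool bsuccess, int iResult, const wchar_t* szPath) const {
        if (!m_handler) return;

        ConversionResult result;
        result.success = bsuccess;
        result.resultCode = iResult;
        // Copy the path into an owned string
        result.path = szPath ? szPath : L"";
        m_handler(result);
    }

private:
    Handler m_handler;
};
```

You could keep a `ConversionNotifier` as a member of the listener and call `notify(bsuccess, iResult, szPath)` from `onRecording2MP4Done()`.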

## Step 2: Initialize Recording Controller

```cpp
#include "MeetingRecordingCtrlEventListener.h"
#include <iostream>

using namespace ZOOMSDK;

// Global variables
IMeetingService* g_meetingService = nullptr;
IMeetingRecordingController* g_recordController = nullptr;
MeetingRecordingCtrlEventListener* g_recordListener = nullptr;
IMeetingParticipantsController* g_participantsController = nullptr;

void attemptToStartRecording();  // Defined in Step 4

void initializeRecording(IMeetingService* meetingService) {
    if (!meetingService) return;
    g_meetingService = meetingService;
    
    // Get recording controller
    g_recordController = meetingService->GetMeetingRecordingController();
    if (!g_recordController) {
        std::cerr << "Failed to get recording controller" << std::endl;
        return;
    }
    
    // Get participants controller (needed for permission checks)
    g_participantsController = meetingService->GetMeetingParticipantsController();
    
    // Create and set event listener
    g_recordListener = new MeetingRecordingCtrlEventListener(
        []() {
            // Called when recording privilege is granted
            attemptToStartRecording();
        }
    );
    
    SDKError err = g_recordController->SetEvent(g_recordListener);
    if (err != SDKERR_SUCCESS) {
        std::cerr << "Failed to set recording listener: " << err << std::endl;
        return;
    }
    
    std::cout << "Recording controller initialized" << std::endl;
}
```

## Step 3: Check Recording Permission

```cpp
bool canStartRecording() {
    if (!g_recordController) return false;
    
    // Check if local recording is supported
    if (!g_recordController->IsSupportLocalRecording()) {
        std::cout << "Local recording not supported" << std::endl;
        return false;
    }
    
    // Check if we can start recording
    // false = local recording, 0 = current user
    SDKError err = g_recordController->CanStartRecording(false, 0);
    
    if (err == SDKERR_SUCCESS) {
        std::cout << "Can start recording" << std::endl;
        return true;
    } else if (err == SDKERR_NO_PERMISSION) {
        std::cout << "No recording permission - requesting..." << std::endl;
        
        // Request permission from host
        g_recordController->RequestLocalRecordingPrivilege();
        return false;
    } else {
        std::cerr << "Cannot start recording: " << err << std::endl;
        return false;
    }
}
```
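
`canStartRecording()` sends a new request every time it sees `SDKERR_NO_PERMISSION`, so calling it repeatedly can prompt the host more than once. A small gate can limit this. `PrivilegeRequestGate` and `RequestOutcome` are hypothetical, and the policy (one pending request, stop after a denial, retry timeouts up to a limit) is an assumption you may want to adjust.

```cpp
// Hypothetical stand-in for the granted/denied/timeout request statuses
enum class RequestOutcome { Granted, Denied, Timeout };

// Hypothetical gate placed in front of RequestLocalRecordingPrivilege()
class PrivilegeRequestGate {
public:
    explicit PrivilegeRequestGate(int maxAttempts) : m_maxAttempts(maxAttempts) {}

    // Returns true if the caller may send a request now
    bool tryBeginRequest() {
        if (m_pending || m_denied || m_attempts >= m_maxAttempts) return false;
        m_pending = true;
        ++m_attempts;
        return true;
    }

    // Call from onLocalRecordingPrivilegeRequestStatus()
    void onOutcome(RequestOutcome outcome) {
        m_pending = false;
        if (outcome == RequestOutcome::Denied) m_denied = true;  // Assumed policy: do not ask again
        if (outcome == RequestOutcome::Granted) m_attempts = 0;  // Allow new requests if revoked later
    }

private:
    int m_maxAttempts;
    int m_attempts = 0;
    bool m_pending = false;
    bool m_denied = false;
};
```

In the `SDKERR_NO_PERMISSION` branch, call `RequestLocalRecordingPrivilege()` only when `tryBeginRequest()` returns `true`.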

## Step 4: Start/Stop Recording

### Start Local Recording

```cpp
void attemptToStartRecording() {
    if (!g_recordController) return;
    
    if (!canStartRecording()) {
        return;  // Permission request will trigger callback when granted
    }
    
    time_t startTime;
    SDKError err = g_recordController->StartRecording(startTime);
    
    if (err == SDKERR_SUCCESS) {
        std::cout << "Recording started at: " << startTime << std::endl;
    } else {
        std::cerr << "Failed to start recording: " << err << std::endl;
    }
}
```

### Stop Recording

```cpp
void stopRecording() {
    if (!g_recordController) return;
    
    SDKError err = g_recordController->StopRecording();
    
    if (err == SDKERR_SUCCESS) {
        std::cout << "Recording stopped" << std::endl;
        // Wait for onRecording2MP4Done callback for final file path
    } else {
        std::cerr << "Failed to stop recording: " << err << std::endl;
    }
}
```

### Pause/Resume Recording

```cpp
void pauseRecording() {
    if (!g_recordController) return;
    
    SDKError err = g_recordController->PauseRecording();
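    if (err == SDKERR_SUCCESS) {
        std::cout << "Recording paused" << std::endl;
    } else {
        std::cerr << "Failed to pause recording: " << err << std::endl;
    }
}

void resumeRecording() {
    if (!g_recordController) return;
    
    SDKError err = g_recordController->ResumeRecording();
    if (err == SDKERR_SUCCESS) {
        std::cout << "Recording resumed" << std::endl;
    } else {
        std::cerr << "Failed to resume recording: " << err << std::endl;
    }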
}
```
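
Pause, resume, and stop only make sense in certain states. A minimal sketch of tracking that state from `onRecordingStatus()` follows, which can be used to enable or disable UI buttons. `Status` is a local stand-in for `RecordingStatus` and `RecordingStateTracker` is hypothetical. `Recording_DiskFull` ends the recording.

```cpp
// Local stand-in for the SDK's RecordingStatus values
enum class Status { Start, Stop, DiskFull, Pause, Connecting };

// Hypothetical tracker fed from onRecordingStatus()
class RecordingStateTracker {
public:
    void onStatus(Status status) {
        switch (status) {
            case Status::Start:      m_state = State::Recording;  break;
            case Status::Pause:      m_state = State::Paused;     break;
            case Status::Connecting: m_state = State::Connecting; break;
            case Status::Stop:
            case Status::DiskFull:   m_state = State::Stopped;    break;  // Recording stops if the disk is full
        }
    }

    bool canPause() const  { return m_state == State::Recording; }
    bool canResume() const { return m_state == State::Paused; }
    bool canStop() const   { return canPause() || canResume(); }

private:
    enum class State { Stopped, Connecting, Recording, Paused };
    State m_state = State::Stopped;
};
```

Driving the state from the callback, rather than from the return value of each call, keeps it in sync when the recording stops on its own.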

## Step 5: Handle Permission Flow

The host can record directly. Other participants must request recording permission from the host first:

```cpp
void onInMeeting(IMeetingService* meetingService) {
    initializeRecording(meetingService);
    
    // Check if we're the host
    IUserInfo* myInfo = g_participantsController->GetMySelfUser();
    if (myInfo && myInfo->IsHost()) {
        std::cout << "We are host - can record directly" << std::endl;
        attemptToStartRecording();
    } else {
        std::cout << "Not host - need to request permission" << std::endl;
        if (!canStartRecording()) {
            // Wait for onRecordPrivilegeChanged callback
        }
    }
}

void onIsHost() {
    std::cout << "Now host - can start recording" << std::endl;
    attemptToStartRecording();
}

void onIsCoHost() {
    std::cout << "Now co-host - checking recording permission" << std::endl;
    attemptToStartRecording();
}
```
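
Several paths call `attemptToStartRecording()`: joining, a role change, and `onRecordPrivilegeChanged(true)`. If two of them fire close together, the app may try to start a recording that is already running. A sketch of making the start idempotent follows. `StartGuard` is hypothetical and uses no locking, so call it from one thread only.

```cpp
#include <functional>

// Hypothetical guard; for single-threaded use (no locking)
class StartGuard {
public:
    // Runs startFn unless a recording is already active.
    // startFn should return true when StartRecording() succeeded.
    bool run(const std::function<bool()>& startFn) {
        if (m_active) return false;
        m_active = startFn();  // A failed start leaves the guard open for a retry
        return m_active;
    }

    // Call when the recording ends (Recording_Stop or Recording_DiskFull)
    void reset() { m_active = false; }

private:
    bool m_active = false;
};
```

The flag is set as soon as the start call succeeds, so it also covers any gap before `Recording_Start` is reported.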

## Step 6: Monitor Encoder Process (zTscoder.exe)

After `StopRecording()`, Zoom runs `zTscoder.exe` to convert the recording to MP4. Poll for this process to detect when the conversion ends:

```cpp
#include <windows.h>
#include <tlhelp32.h>

bool encoderHasStarted = false;
bool encoderFinished = false;

bool IsProcessRunning(const std::wstring& processName) {
    PROCESSENTRY32 entry;
    entry.dwSize = sizeof(entry);
    
    HANDLE snapshot = CreateToolhelp32Snapshot(TH32CS_SNAPPROCESS, 0);
    if (snapshot == INVALID_HANDLE_VALUE) return false;
    
    if (!Process32First(snapshot, &entry)) {
        CloseHandle(snapshot);
        return false;
    }
    
    do {
        if (std::wstring(entry.szExeFile) == processName) {
            CloseHandle(snapshot);
            return true;
        }
    } while (Process32Next(snapshot, &entry));
    
    CloseHandle(snapshot);
    return false;
}

void monitorEncoder() {
    const std::wstring encoderProcess = L"zTscoder.exe";
    
    // Check if encoder started
    if (IsProcessRunning(encoderProcess)) {
        encoderHasStarted = true;
        std::cout << "Encoder is running..." << std::endl;
    }
    
    // Check if encoder finished
    if (encoderHasStarted && !IsProcessRunning(encoderProcess)) {
        encoderFinished = true;
        std::cout << "Encoder finished - recording ready" << std::endl;
        
        // Now you can upload/move the recording file
        uploadRecording();
    }
}
```
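
The two global flags are never reset, so they cannot tell a second conversion from the first. If one run may produce several recordings, an edge detector that fires once per running-to-exited transition is one alternative. `EncoderEdgeDetector` is a hypothetical helper, and it assumes the polling interval is short enough to observe the encoder at least once while it runs.

```cpp
// Hypothetical: reports each running -> exited transition exactly once
class EncoderEdgeDetector {
public:
    // Pass the latest IsProcessRunning() result; returns true when a run just ended.
    // Assumption: a conversion shorter than one polling interval goes unnoticed.
    bool update(bool running) {
        const bool justFinished = m_wasRunning && !running;
        m_wasRunning = running;
        return justFinished;
    }

private:
    bool m_wasRunning = false;
};
```

Matching by name also picks up a `zTscoder.exe` started by another Zoom process on the machine, and an exit does not prove success. Where it is enabled, `onRecording2MP4Done()` is the more precise signal.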

## Complete Integration Example

```cpp
// Message loop with encoder monitoring
int main() {
    LoadConfig();
    InitSDK();
    
    MSG msg;
    const std::wstring encoderProcess = L"zTscoder.exe";
    
    while (!g_exit && GetMessage(&msg, nullptr, 0, 0) != 0) {
        TranslateMessage(&msg);
        DispatchMessage(&msg);
        
        // Monitor encoder after recording stops
        if (IsProcessRunning(encoderProcess)) {
            encoderHasStarted = true;
        }
    }
    
    // Wait for encoder to finish before cleanup
    while (encoderHasStarted && !encoderFinished) {
        if (!IsProcessRunning(encoderProcess)) {
            encoderFinished = true;
            std::cout << "Recording conversion complete" << std::endl;
            
            // Upload or process the recording file
            processRecordingFile();
        }
        Sleep(1000);  // Check every second
    }
    
    // Cleanup
    if (meetingService) DestroyMeetingService(meetingService);
    if (authService) DestroyAuthService(authService);
    CleanUPSDK();
    
    return 0;
}
```
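
The shutdown loop above has no upper bound, and it is skipped entirely if the encoder has not been seen by the time the message loop exits. A sketch of a bounded wait with a grace period for a late start follows. `waitForEncoder`, `EncoderWait`, and the poll counts are hypothetical; the process check and the delay are passed in as callables.

```cpp
#include <functional>

// Hypothetical result of the shutdown wait
enum class EncoderWait { Finished, NeverStarted, TimedOut };

// Hypothetical helper. startGracePolls: polls to allow for the encoder to appear.
// maxPolls: total polls before giving up.
EncoderWait waitForEncoder(const std::function<bool()>& isRunning,
                           const std::function<void()>& pause,
                           bool alreadySeen,
                           int startGracePolls,
                           int maxPolls) {
    bool seen = alreadySeen;
    for (int poll = 1; poll <= maxPolls; ++poll) {
        if (isRunning()) {
            seen = true;
        } else if (seen) {
            return EncoderWait::Finished;      // Was running, has now exited
        } else if (poll >= startGracePolls) {
            return EncoderWait::NeverStarted;  // Grace period used up
        }
        pause();
    }
    return EncoderWait::TimedOut;
}
```

For example, pass `[&] { return IsProcessRunning(encoderProcess); }`, `[] { Sleep(1000); }`, and `encoderHasStarted`. A `pause` that also pumps messages would let SDK callbacks keep arriving during the wait.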

## Recording Status Values

```cpp
enum RecordingStatus {
    Recording_Start,       // Recording started
    Recording_Stop,        // Recording stopped
    Recording_DiskFull,    // Disk full error
    Recording_Pause,       // Recording paused
    Recording_Connecting   // Connecting to recording service
};
```

## Permission Request Status Values

```cpp
enum RequestLocalRecordingStatus {
    LocalRecordingRequestStatus_Granted,   // Request approved
    LocalRecordingRequestStatus_Denied,    // Request denied
    LocalRecordingRequestStatus_Timeout,   // Request timed out
    LocalRecordingRequestStatus_None       // No status
};
```

## Recording File Location

Local recordings are saved to the user's Zoom recordings folder:
- Default: `%USERPROFILE%\Documents\Zoom\`
- Meeting subfolder: `Meeting ID - Date/`

The `onRecording2MP4Done()` callback provides the exact path in `szPath`.

## Error Handling

```cpp
time_t startTime = 0;
SDKError err = g_recordController->StartRecording(startTime);
switch (err) {
    case SDKERR_SUCCESS:
        std::cout << "Recording started" << std::endl;
        break;
    case SDKERR_NO_PERMISSION:
        std::cerr << "No permission to record" << std::endl;
        g_recordController->RequestLocalRecordingPrivilege();
        break;
    case SDKERR_WRONG_USAGE:
        std::cerr << "Cannot record now (meeting not started?)" << std::endl;
        break;
    case SDKERR_SERVICE_FAILED:
        std::cerr << "Recording service failed" << std::endl;
        break;
    case SDKERR_NO_RECORDING_IN_PROGRESS:
        std::cerr << "No recording in progress" << std::endl;
        break;
    default:
        std::cerr << "Error: " << err << std::endl;
}
```
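
Beyond logging, each error suggests a different next step. One way to keep that policy in a single testable place is sketched below. `StartError`, `NextAction`, and `nextActionFor` are hypothetical stand-ins, and treating `SDKERR_SERVICE_FAILED` as retryable is an assumption rather than documented behavior.

```cpp
// Hypothetical stand-ins for the SDKError values StartRecording() may return
enum class StartError { Success, NoPermission, WrongUsage, ServiceFailed, Other };

enum class NextAction { None, RequestPrivilege, WaitForInMeeting, RetryLater, Abort };

// retriesUsed: how many retries have already been made for this recording
NextAction nextActionFor(StartError err, int retriesUsed, int maxRetries) {
    switch (err) {
        case StartError::Success:
            return NextAction::None;
        case StartError::NoPermission:
            return NextAction::RequestPrivilege;
        case StartError::WrongUsage:
            return NextAction::WaitForInMeeting;  // Assumes the meeting has not started yet
        case StartError::ServiceFailed:
            // Assumption: may be transient, so retry a bounded number of times
            return retriesUsed < maxRetries ? NextAction::RetryLater : NextAction::Abort;
        default:
            return NextAction::Abort;
    }
}
```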

## Common Pitfalls

1. **Permission timing**: Check permission only after the meeting status reaches `MEETING_STATUS_INMEETING`
2. **Host vs participant**: Non-hosts must request permission before recording
3. **Encoder wait**: After `StopRecording()`, wait for `zTscoder.exe` to finish before using the file or cleaning up the SDK
4. **MP4 callback**: `onRecording2MP4Done()` fires only if you call `EnableLocalRecordingConvertProgressBarDialog(false)` before the meeting starts
5. **Disk space**: Recording stops when the disk is full (monitor `Recording_DiskFull`)
6. **View mode**: To record gallery view, call `SwitchToVideoWall()` before starting the recording
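
Pitfalls 4 and 5 can be checked up front. In this C++17 sketch, `enableMp4Callbacks` and `hasEnoughDiskSpace` are hypothetical helpers. It assumes the dialog setting is reached through `GetMeetingConfiguration()` on the meeting service, and the free-space threshold is yours to choose.

```cpp
#include <cstdint>
#include <filesystem>
#include <system_error>

// Hypothetical helper for pitfall 4; call before joining or starting the meeting.
// Assumption: the setting lives on the object returned by GetMeetingConfiguration().
template <typename MeetingService>
bool enableMp4Callbacks(MeetingService* meetingService) {
    if (!meetingService) return false;
    auto* config = meetingService->GetMeetingConfiguration();
    if (!config) return false;
    config->EnableLocalRecordingConvertProgressBarDialog(false);
    return true;
}

// Hypothetical helper for pitfall 5; call before StartRecording()
bool hasEnoughDiskSpace(const std::filesystem::path& recordingDir, std::uintmax_t minBytes) {
    std::error_code ec;
    const std::filesystem::space_info info = std::filesystem::space(recordingDir, ec);
    if (ec) return false;  // Treat a missing or unreadable path as a failed check
    return info.available >= minBytes;
}
```

The space check only covers the moment recording starts, so keep handling `Recording_DiskFull` during the meeting.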

## Gallery View Recording

To record gallery view instead of active speaker view, switch the layout before calling `StartRecording()`:

```cpp
void switchToGalleryView() {
    IMeetingUIController* uiController = g_meetingService->GetUIController();
    if (uiController) {
        SDKError err = uiController->SwitchToVideoWall();
        if (err != SDKERR_SUCCESS) {
            std::cerr << "Failed to switch to gallery view" << std::endl;
        }
    }
}

void switchToActiveSpeaker() {
    IMeetingUIController* uiController = g_meetingService->GetUIController();
    if (uiController) {
        uiController->SwitchToActiveSpeaker();
    }
}
```
