# Raw Video Capture Example

## Overview

This guide shows how to capture raw video data from Zoom meetings using the Windows Meeting SDK. Raw data is delivered in **YUV420 (I420) format** for video and **PCM format** for audio.

---

## Raw Recording vs Raw Streaming

There are **two ways** to access raw data in the Zoom SDK:

| Method | Permission Source | How to Get Permission | Use Case |
|--------|-------------------|----------------------|----------|
| **Raw Recording** | Local recording permission | Host/co-host OR request from host | Capture data with "recording" consent dialog |
| **Raw Streaming** | Live streaming permission | Host must have a licensed Pro/Business/Education/Enterprise account | Capture data with "streaming" consent dialog |

**Key differences**:
- **Raw Recording**: Disables local recording (`.mp4`) for the SDK user. Host can still cloud record.
- **Raw Streaming**: Other participants see "live streaming" notification instead of "recording".
- Both give you the same raw data access (YUV420 video, PCM audio).

**SDK Version Requirements**:
- Raw recording: SDK 5.9.0+
- Raw streaming by host: SDK 5.11.0+
- Raw streaming by non-host: SDK 5.12.8+
- Request local recording permission: SDK 5.13.5+
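
These minimums have to be compared numerically, because as plain strings `"5.9.0"` sorts after `"5.11.0"`. Here is a minimal sketch of such a check, assuming you already have the version as a dotted string. `RawFeature`, `ParseVersion`, and `SupportsFeature` are hypothetical helpers, not SDK APIs.

```cpp
#include <array>
#include <sstream>
#include <string>

// Hypothetical helpers for illustration; not part of the Zoom SDK
using SdkVersion = std::array<int, 3>;  // {major, minor, patch}

enum class RawFeature { Recording, StreamingByHost, StreamingByNonHost, RequestLocalRecording };

// Reads the first three numeric fields; a trailing build number is ignored
SdkVersion ParseVersion(const std::string& text) {
    SdkVersion v{{0, 0, 0}};
    char dot = 0;
    std::istringstream in(text);
    in >> v[0] >> dot >> v[1] >> dot >> v[2];
    return v;
}

bool SupportsFeature(const std::string& version, RawFeature feature) {
    SdkVersion minimum{{0, 0, 0}};
    switch (feature) {
        case RawFeature::Recording:             minimum = {{5, 9, 0}};  break;
        case RawFeature::StreamingByHost:       minimum = {{5, 11, 0}}; break;
        case RawFeature::StreamingByNonHost:    minimum = {{5, 12, 8}}; break;
        case RawFeature::RequestLocalRecording: minimum = {{5, 13, 5}}; break;
    }
    // std::array compares element by element, which matches version ordering
    return ParseVersion(version) >= minimum;
}
```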

---

## Permission Requirements

### For Raw Recording

The meeting must have **local recording enabled**, AND you must meet **one** of:
- You are the meeting host or co-host
- You have been granted local recording permission by the host
- You joined with an OAuth app privilege token (see below)

### For Raw Streaming

You must meet **all** of:
- Current user has raw live streaming permission
- Meeting host has a Pro, Business, Education, or Enterprise account
- Meeting host is licensed for live streaming
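
The two rule sets differ in shape: recording needs one precondition plus any one of three grants, while streaming needs all three conditions. The following sketch encodes them as written above; `RawAccessState` and both functions are hypothetical names, and filling in the flags is left to your application.

```cpp
// Hypothetical snapshot of permission facts; not a Zoom SDK type
struct RawAccessState {
    bool localRecordingEnabled = false;
    bool isHostOrCoHost = false;
    bool recordingGrantedByHost = false;
    bool hasAppPrivilegeToken = false;
    bool hasRawStreamPermission = false;
    bool hostHasEligiblePlan = false;  // Pro, Business, Education, or Enterprise
    bool hostLicensedForStreaming = false;
};

// Local recording must be enabled, plus ANY one of the three grants
bool MeetsRawRecordingRules(const RawAccessState& s) {
    return s.localRecordingEnabled &&
           (s.isHostOrCoHost || s.recordingGrantedByHost || s.hasAppPrivilegeToken);
}

// ALL three conditions must hold
bool MeetsRawStreamingRules(const RawAccessState& s) {
    return s.hasRawStreamPermission && s.hostHasEligiblePlan && s.hostLicensedForStreaming;
}
```

A check like this only helps choose which path to try first; the SDK's return codes remain the final word.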

### OAuth App Privilege Token (Advanced)

You can skip the "request permission from host" step by using OAuth tokens:

**For recording**:
1. OAuth app requests `Meeting_token:read:admin:local_recording` (admin) or `Meeting_token:read:local_recording` (user)
2. Call REST API: `GET /meetings/{meetingId}/jointoken/local_recording`
3. Pass token to SDK via `app_privilege_token` join parameter

**For streaming**:
1. OAuth app requests `Meeting_token:read:admin:live_streaming` (admin) or `Meeting_token:read:live_streaming` (user)
2. Call REST API: `GET /meetings/{meetingId}/jointoken/live_streaming`
3. Pass token to SDK via `app_privilege_token` join parameter
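
Both flows differ only in one suffix, so the scope name and endpoint path can be derived together. A minimal sketch, using the strings exactly as listed above; `TokenKind`, `JoinTokenPath`, and `RequiredScope` are hypothetical helpers, and the HTTP request itself is omitted.

```cpp
#include <string>

// Hypothetical helpers for illustration; not part of the Zoom SDK
enum class TokenKind { LocalRecording, LiveStreaming };

std::string TokenSuffix(TokenKind kind) {
    return kind == TokenKind::LocalRecording ? "local_recording" : "live_streaming";
}

// Path for the GET request, relative to the REST API base URL
std::string JoinTokenPath(const std::string& meetingId, TokenKind kind) {
    return "/meetings/" + meetingId + "/jointoken/" + TokenSuffix(kind);
}

// Admin-level scopes contain an extra "admin:" segment
std::string RequiredScope(TokenKind kind, bool admin) {
    return std::string("Meeting_token:read:") + (admin ? "admin:" : "") + TokenSuffix(kind);
}
```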

---

## Complete Workflow

### Step 1: Join Meeting Successfully

Before capturing video, you must:
1. ✅ Initialize SDK
2. ✅ Authenticate with JWT token
3. ✅ Join meeting successfully (`MEETING_STATUS_INMEETING`)

See [Authentication Pattern](authentication-pattern.md) for this setup.

---

### Step 2: Start Raw Recording (or Streaming)

**CRITICAL**: You MUST start raw data access before you can capture video data, either with `StartRawRecording()` or with the raw streaming alternative described later in this step.

```cpp
#include <chrono>
#include <iostream>
#include <thread>

void OnInMeeting() {
    std::cout << "[VIDEO] In meeting! Starting video capture..." << std::endl;
    
    // Get recording controller
    IMeetingRecordingController* recordingCtrl = 
        meetingService->GetMeetingRecordingController();
    
    if (!recordingCtrl) {
        std::cerr << "[VIDEO] ERROR: Failed to get recording controller" << std::endl;
        return;
    }
    
    // Check if we can start recording (false = local recording, not cloud)
    SDKError canStart = recordingCtrl->CanStartRecording(false, 0);
    if (canStart != SDKERR_SUCCESS) {
        std::cerr << "[VIDEO] Cannot start recording: " << canStart << std::endl;
        return;
    }
    
    // Start raw recording (this enables raw data capture)
    SDKError err = recordingCtrl->StartRawRecording();
    if (err != SDKERR_SUCCESS) {
        std::cerr << "[VIDEO] StartRawRecording failed: " << err << std::endl;
        return;
    }
    
    std::cout << "[VIDEO] Raw recording started!" << std::endl;
    
    // Wait a moment for recording to initialize
    std::this_thread::sleep_for(std::chrono::milliseconds(500));
    
    // Continue to Step 3...
}
```

**Important notes**:
- `StartRawRecording()` does NOT create a recording file on disk
- It only enables raw data capture via SDK callbacks
- You need to be host/co-host, be granted local recording permission by the host, OR join with an app privilege token
- If you get `SDKERR_WRONG_USAGE` or `SDKERR_NO_PERMISSION`, check these permissions first

**Alternative: Use Raw Streaming instead**:
```cpp
// If you have streaming permission instead of recording permission
IMeetingLiveStreamController* streamCtrl = meetingService->GetMeetingLiveStreamController();

SDKError err = streamCtrl->StartRawLiveStream();
if (err != SDKERR_SUCCESS) {
    std::cerr << "[VIDEO] StartRawLiveStream failed: " << err << std::endl;
    return;
}

std::cout << "[VIDEO] Raw streaming started!" << std::endl;
// Same subscription process applies after this
```

**Requesting permission at runtime**:
```cpp
// If you're not the host, request permission
IMeetingLiveStreamController* streamCtrl = meetingService->GetMeetingLiveStreamController();
if (streamCtrl) {
    // Verify the method name and argument order against your SDK version's headers
    streamCtrl->RequestRawLiveStream(L"My AI Bot", L"https://example.com/description");
}

// The request is asynchronous: onRawLiveStreamPrivilegeChanged reports when it is granted
```
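
Because the answer arrives later through a callback, streaming should start from that callback rather than right after the request. One possible sketch, assuming the callback reports the new privilege as a `bool`; `StreamStartGate` is a hypothetical helper that you would call from your own event listener.

```cpp
#include <functional>
#include <utility>

// Hypothetical helper; not part of the Zoom SDK
class StreamStartGate {
public:
    explicit StreamStartGate(std::function<void()> start) : start_(std::move(start)) {}

    // Assumption: forwarded from onRawLiveStreamPrivilegeChanged with a bool flag
    void OnPrivilegeChanged(bool hasPrivilege) {
        if (!hasPrivilege) {
            started_ = false;  // Allow a fresh start if permission is granted again
            return;
        }
        if (!started_) {
            started_ = true;   // Ignore repeated "granted" notifications
            start_();
        }
    }

private:
    std::function<void()> start_;
    bool started_ = false;
};
```

The `start` function would typically start raw streaming and then subscribe to video.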

---

### Step 3: Get Participant IDs

You need to know which user's video you want to capture:

```cpp
// Get participants controller
IMeetingParticipantsController* participantsCtrl = 
    meetingService->GetMeetingParticipantsController();

if (!participantsCtrl) {
    std::cerr << "[VIDEO] Failed to get participants controller" << std::endl;
    return;
}

// Get list of all participants
IList<unsigned int>* participantList = participantsCtrl->GetParticipantsList();

if (!participantList || participantList->GetCount() == 0) {
    std::cerr << "[VIDEO] No participants in meeting" << std::endl;
    return;
}

// Get first participant's user ID
uint32_t userId = participantList->GetItem(0);
std::cout << "[VIDEO] Found participant: " << userId << std::endl;

// You can also get the user's name:
IUserInfo* userInfo = participantsCtrl->GetUserByUserID(userId);
if (userInfo) {
    const wchar_t* userName = userInfo->GetUserName();
    std::wcout << L"[VIDEO] User name: " << userName << std::endl;
}
```

**How to capture specific users**:
- **All participants**: Loop through `participantList` and subscribe to each
- **Active speaker**: Use `IMeetingVideoController()->GetActiveVideoUserID()`
- **Yourself**: Use `IMeetingParticipantsController()->GetMySelfUser()->GetUserID()`
- **Specific name**: Loop and match `GetUserName()`
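
The selection logic is easier to test once IDs and names are copied out of the SDK objects. A minimal sketch, assuming you fill a vector from `participantList` and `GetUserName()`; `Participant`, `FindUserByName`, and `OtherParticipants` are hypothetical names.

```cpp
#include <cstdint>
#include <string>
#include <vector>

// Hypothetical plain copy of the fields read from IUserInfo
struct Participant {
    uint32_t userId;
    std::wstring name;
};

// Returns the first exact match, or 0 (not a valid user ID) if none is found
uint32_t FindUserByName(const std::vector<Participant>& users, const std::wstring& name) {
    for (const Participant& user : users) {
        if (user.name == name) return user.userId;
    }
    return 0;
}

// Returns every user ID except your own
std::vector<uint32_t> OtherParticipants(const std::vector<Participant>& users, uint32_t selfId) {
    std::vector<uint32_t> ids;
    for (const Participant& user : users) {
        if (user.userId != selfId) ids.push_back(user.userId);
    }
    return ids;
}
```

Display names are not guaranteed to be unique, so prefer user IDs once you have them.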

---

### Step 4: Implement Renderer Delegate

This class receives the video frames:

**ZoomSDKRendererDelegate.h**:
```cpp
#pragma once
#include <windows.h>
#include <cstdint>
#include <rawdata/rawdata_renderer_interface.h>
#include <zoom_sdk_raw_data_def.h>
#include <fstream>
#include <iostream>

using namespace ZOOM_SDK_NAMESPACE;

class ZoomSDKRendererDelegate : public IZoomSDKRendererDelegate {
public:
    ZoomSDKRendererDelegate();
    ~ZoomSDKRendererDelegate();
    
    // Called when a new video frame arrives
    void onRawDataFrameReceived(YUVRawDataI420* data) override;
    
    // Called when raw data status changes
    void onRawDataStatusChanged(RawDataStatus status) override;
    
    // Called before renderer is destroyed
    void onRendererBeDestroyed() override;

private:
    void SaveToRawYUVFile(YUVRawDataI420* data);
    int frameCount;
};
```

**ZoomSDKRendererDelegate.cpp**:
```cpp
#include "ZoomSDKRendererDelegate.h"

ZoomSDKRendererDelegate::ZoomSDKRendererDelegate() : frameCount(0) {
    std::cout << "[VIDEO] Renderer delegate created" << std::endl;
}

ZoomSDKRendererDelegate::~ZoomSDKRendererDelegate() {
    std::cout << "[VIDEO] Renderer destroyed. Total frames: " << frameCount << std::endl;
}

void ZoomSDKRendererDelegate::onRawDataFrameReceived(YUVRawDataI420* data) {
    if (!data) return;
    
    // Get frame dimensions
    int width = data->GetStreamWidth();
    int height = data->GetStreamHeight();
    
    // Get rotation (0, 90, 180, 270 degrees)
    int rotation = data->GetRotation();
    
    // Log every 30 frames (every ~1 second at 30fps)
    if (frameCount % 30 == 0) {
        std::cout << "[VIDEO] Frame " << frameCount 
                  << " - " << width << "x" << height 
                  << " (rotation: " << rotation << "°)" << std::endl;
    }
    
    // Process the frame (save to file, encode, analyze, etc.)
    SaveToRawYUVFile(data);
    
    frameCount++;
}

void ZoomSDKRendererDelegate::onRawDataStatusChanged(RawDataStatus status) {
    switch (status) {
        case RawData_On:
            std::cout << "[VIDEO] Raw data ON" << std::endl;
            break;
        case RawData_Off:
            std::cout << "[VIDEO] Raw data OFF" << std::endl;
            break;
        default:
            std::cout << "[VIDEO] Status: " << status << std::endl;
            break;
    }
}

void ZoomSDKRendererDelegate::onRendererBeDestroyed() {
    std::cout << "[VIDEO] Renderer being destroyed" << std::endl;
}

void ZoomSDKRendererDelegate::SaveToRawYUVFile(YUVRawDataI420* data) {
    // Open output file in append binary mode
    std::ofstream outputFile("output.yuv", std::ios::out | std::ios::binary | std::ios::app);
    if (!outputFile.is_open()) {
        std::cerr << "[VIDEO] Error opening output.yuv" << std::endl;
        return;
    }
    
    // YUV420 format: Y plane + U plane + V plane
    size_t ySize = data->GetStreamWidth() * data->GetStreamHeight();
    size_t uvSize = ySize / 4;  // U and V are quarter size each
    
    // Write planes in order: Y, U, V
    outputFile.write(data->GetYBuffer(), ySize);
    outputFile.write(data->GetUBuffer(), uvSize);
    outputFile.write(data->GetVBuffer(), uvSize);
    
    outputFile.close();
}
```

---

### Step 5: Create Renderer and Subscribe

```cpp
// Create renderer helper and delegate
IZoomSDKVideoSource* videoHelper = nullptr;
ZoomSDKRendererDelegate* videoDelegate = new ZoomSDKRendererDelegate();

SDKError err = createRenderer(&videoHelper, videoDelegate);
if (err != SDKERR_SUCCESS || !videoHelper) {
    std::cerr << "[VIDEO] Failed to create renderer: " << err << std::endl;
    delete videoDelegate;
    return;
}

// Set desired resolution (affects CPU/bandwidth usage)
videoHelper->setRawDataResolution(ZoomSDKResolution_720P);
// Other options: ZoomSDKResolution_90P, 180P, 360P, 720P, 1080P

// Subscribe to user's video stream
err = videoHelper->subscribe(userId, RAW_DATA_TYPE_VIDEO);
if (err != SDKERR_SUCCESS) {
    std::cerr << "[VIDEO] Subscribe failed: " << err << std::endl;
    return;
}

std::cout << "[VIDEO] Successfully subscribed! Frames will arrive in onRawDataFrameReceived()" << std::endl;
```

**Important notes**:
- Use `createRenderer()` (global function), not `CreateRenderer()` or `new`
- Set resolution BEFORE subscribing
- Higher resolutions = more CPU/bandwidth but better quality
- Frames arrive asynchronously in `onRawDataFrameReceived()`

---

## YUV420 (I420) Format Explained

### What is YUV420?

YUV420 separates an image into three planes:
- **Y (luma)**: Brightness information (full resolution)
- **U (Cb, blue-difference)**: Color information (half width, half height: a quarter of the samples)
- **V (Cr, red-difference)**: Color information (half width, half height: a quarter of the samples)

### Memory Layout

For a 1920x1080 frame:

```
Total bytes: 1920 * 1080 * 1.5 = 3,110,400 bytes

Y plane: [0 to 2,073,599]       (1920 * 1080 = 2,073,600 bytes)
U plane: [2,073,600 to 2,592,639]  (960 * 540 = 518,400 bytes)
V plane: [2,592,640 to 3,110,399]  (960 * 540 = 518,400 bytes)
```

**Formula**:
```cpp
size_t ySize = width * height;
size_t uSize = (width / 2) * (height / 2) = width * height / 4;
size_t vSize = (width / 2) * (height / 2) = width * height / 4;
size_t totalSize = ySize + uSize + vSize = width * height * 1.5;
```
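
The same formula gives the offset of each plane inside a packed Y, U, V buffer. A minimal sketch, assuming even dimensions and no row padding; `I420Layout` and `ComputeI420Layout` are hypothetical names.

```cpp
#include <cstddef>

// Hypothetical helper type; not part of the Zoom SDK
struct I420Layout {
    size_t ySize;
    size_t uvSize;     // Size of U, and also of V
    size_t uOffset;    // U starts right after Y
    size_t vOffset;    // V starts right after U
    size_t totalSize;
};

// Assumption: width and height are even and rows are tightly packed
I420Layout ComputeI420Layout(size_t width, size_t height) {
    I420Layout layout{};
    layout.ySize = width * height;
    layout.uvSize = (width / 2) * (height / 2);
    layout.uOffset = layout.ySize;
    layout.vOffset = layout.uOffset + layout.uvSize;
    layout.totalSize = layout.vOffset + layout.uvSize;
    return layout;
}
```

For 1920x1080 this places U at byte 2,073,600, with U and V at 518,400 bytes each, for a total of 3,110,400 bytes.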

### Accessing Frame Data

```cpp
void ProcessFrame(YUVRawDataI420* data) {
    int width = data->GetStreamWidth();    // e.g., 1920
    int height = data->GetStreamHeight();  // e.g., 1080
    
    // Get pointers to each plane
    const char* yBuffer = data->GetYBuffer();  // Brightness
    const char* uBuffer = data->GetUBuffer();  // Blue-difference
    const char* vBuffer = data->GetVBuffer();  // Red-difference
    
    // Calculate sizes
    size_t ySize = width * height;
    size_t uvSize = (width / 2) * (height / 2);
    
    // Example: Access pixel at (x, y)
    int x = 100, y = 50;
    
    // Y value (full resolution)
    unsigned char yValue = yBuffer[y * width + x];
    
    // U and V values (subsampled 2x2)
    unsigned char uValue = uBuffer[(y/2) * (width/2) + (x/2)];
    unsigned char vValue = vBuffer[(y/2) * (width/2) + (x/2)];
    
    std::cout << "Pixel (" << x << "," << y << "): "
              << "Y=" << (int)yValue << " "
              << "U=" << (int)uValue << " "
              << "V=" << (int)vValue << std::endl;
}
```

### Converting YUV420 to RGB

```cpp
// Integer BT.601 limited-range conversion (Y in 16-235) for a single pixel
void YUVtoRGB(unsigned char y, unsigned char u, unsigned char v, 
              unsigned char& r, unsigned char& g, unsigned char& b) {
    int c = y - 16;
    int d = u - 128;
    int e = v - 128;
    
    int red   = (298 * c + 409 * e + 128) >> 8;
    int green = (298 * c - 100 * d - 208 * e + 128) >> 8;
    int blue  = (298 * c + 516 * d + 128) >> 8;
    
    // Clamp to [0, 255]
    r = (red < 0) ? 0 : (red > 255) ? 255 : red;
    g = (green < 0) ? 0 : (green > 255) ? 255 : green;
    b = (blue < 0) ? 0 : (blue > 255) ? 255 : blue;
}
```
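
To convert a whole frame, the per-pixel formula is combined with the 2x2 chroma indexing from the previous section. A minimal sketch using the same coefficients, assuming even dimensions and tightly packed planes; `I420ToRGB24` is a hypothetical helper.

```cpp
#include <cstddef>
#include <cstdint>
#include <vector>

static uint8_t ClampToByte(int value) {
    return static_cast<uint8_t>(value < 0 ? 0 : (value > 255 ? 255 : value));
}

// Hypothetical helper. Assumption: even width/height, no row padding.
// Returns interleaved R, G, B bytes (3 per pixel).
std::vector<uint8_t> I420ToRGB24(const uint8_t* yPlane, const uint8_t* uPlane,
                                 const uint8_t* vPlane, int width, int height) {
    std::vector<uint8_t> rgb(static_cast<size_t>(width) * height * 3);
    size_t out = 0;
    for (int row = 0; row < height; ++row) {
        for (int col = 0; col < width; ++col) {
            // Each U/V sample is shared by a 2x2 block of Y samples
            const int uvIndex = (row / 2) * (width / 2) + (col / 2);
            const int c = yPlane[row * width + col] - 16;
            const int d = uPlane[uvIndex] - 128;
            const int e = vPlane[uvIndex] - 128;
            rgb[out++] = ClampToByte((298 * c + 409 * e + 128) >> 8);
            rgb[out++] = ClampToByte((298 * c - 100 * d - 208 * e + 128) >> 8);
            rgb[out++] = ClampToByte((298 * c + 516 * d + 128) >> 8);
        }
    }
    return rgb;
}
```

The SDK getters return `char*`, so cast them with `reinterpret_cast<const uint8_t*>` before calling this function.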

---

## Complete Example: Save to File

### Save Raw YUV File

```cpp
#include <fstream>

void SaveToRawYUVFile(YUVRawDataI420* data) {
    std::ofstream file("output.yuv", std::ios::binary | std::ios::app);
    if (!file) return;  // Could not open the output file
    
    size_t ySize = data->GetStreamWidth() * data->GetStreamHeight();
    size_t uvSize = ySize / 4;
    
    file.write(data->GetYBuffer(), ySize);
    file.write(data->GetUBuffer(), uvSize);
    file.write(data->GetVBuffer(), uvSize);
    
    file.close();
}
```

**Play back with ffplay** (`-video_size` must match the width and height of the captured frames):
```bash
ffplay -f rawvideo -pixel_format yuv420p -video_size 1920x1080 -framerate 30 output.yuv
```
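
A raw `.yuv` file has no header, so if frames of different sizes end up in the same file, playback breaks from that point on. One way to avoid this is to write one file per resolution. A minimal sketch; the naming scheme, `YuvFileName`, and `FfplayCommand` are assumptions for illustration, and the flags are the ones shown above.

```cpp
#include <string>

static std::string SizeText(int width, int height) {
    return std::to_string(width) + "x" + std::to_string(height);
}

// Hypothetical naming scheme: one output file per frame size
std::string YuvFileName(int width, int height) {
    return "output_" + SizeText(width, height) + ".yuv";
}

// Builds the matching playback command for that file
std::string FfplayCommand(int width, int height, int fps) {
    return "ffplay -f rawvideo -pixel_format yuv420p -video_size " + SizeText(width, height) +
           " -framerate " + std::to_string(fps) + " " + YuvFileName(width, height);
}
```

Pass `GetStreamWidth()` and `GetStreamHeight()` of each frame to `YuvFileName` in place of the fixed `"output.yuv"`.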

### Save as PNG Images (Using OpenCV)

```cpp
#include <cstring>
#include <string>
#include <opencv2/opencv.hpp>

void SaveAsPNG(YUVRawDataI420* data, int frameNumber) {
    int width = data->GetStreamWidth();
    int height = data->GetStreamHeight();
    
    // Create YUV Mat
    cv::Mat yuvImage(height + height/2, width, CV_8UC1);
    
    // Copy Y plane
    memcpy(yuvImage.data, data->GetYBuffer(), width * height);
    
    // Copy U plane
    memcpy(yuvImage.data + width * height, data->GetUBuffer(), width * height / 4);
    
    // Copy V plane
    memcpy(yuvImage.data + width * height * 5/4, data->GetVBuffer(), width * height / 4);
    
    // Convert to BGR
    cv::Mat bgrImage;
    cv::cvtColor(yuvImage, bgrImage, cv::COLOR_YUV2BGR_I420);
    
    // Save as PNG
    std::string filename = "frame_" + std::to_string(frameNumber) + ".png";
    cv::imwrite(filename, bgrImage);
}
```

---

## Handling Video Rotation

Video streams may be rotated (0°, 90°, 180°, 270°):

```cpp
// SaveFrame() and RotateFrame() are placeholders for your own code
void ProcessFrame(YUVRawDataI420* data) {
    int rotation = data->GetRotation();  // 0, 90, 180, or 270
    
    if (rotation == 0) {
        // Normal orientation, no rotation needed
        SaveFrame(data);
    } else {
        // Need to rotate frame before displaying/processing
        RotateFrame(data, rotation);
        SaveFrame(data);
    }
}
```

**OpenCV rotation** (apply it to the converted BGR image, not to the packed YUV `Mat`):
```cpp
cv::Mat RotateImage(cv::Mat& image, int rotation) {
    cv::Mat rotated;
    switch (rotation) {
        case 90:
            cv::rotate(image, rotated, cv::ROTATE_90_CLOCKWISE);
            break;
        case 180:
            cv::rotate(image, rotated, cv::ROTATE_180);
            break;
        case 270:
            cv::rotate(image, rotated, cv::ROTATE_90_COUNTERCLOCKWISE);
            break;
        default:
            rotated = image;
            break;
    }
    return rotated;
}
```
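
To stay in I420 without OpenCV, each plane can be rotated on its own. A minimal sketch that uses the same clockwise convention as the OpenCV version; `RotatePlane` is a hypothetical helper and assumes tightly packed rows.

```cpp
#include <cstddef>
#include <cstdint>
#include <vector>

// Hypothetical helper. Rotates one 8-bit plane clockwise by 90, 180, or 270 degrees.
// Any other value returns an unchanged copy. For 90 and 270, width and height swap.
std::vector<uint8_t> RotatePlane(const std::vector<uint8_t>& src, size_t width,
                                 size_t height, int rotation) {
    if (rotation != 90 && rotation != 180 && rotation != 270) return src;

    std::vector<uint8_t> dst(src.size());
    for (size_t y = 0; y < height; ++y) {
        for (size_t x = 0; x < width; ++x) {
            size_t index;
            if (rotation == 90) {
                index = x * height + (height - 1 - y);
            } else if (rotation == 180) {
                index = (height - 1 - y) * width + (width - 1 - x);
            } else {
                index = (width - 1 - x) * height + y;
            }
            dst[index] = src[y * width + x];
        }
    }
    return dst;
}
```

Call it three times per frame: once for Y with `width` x `height`, and once each for U and V with `width / 2` x `height / 2`.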

---

## Performance Considerations

### Frame Rate

Video typically arrives at:
- **720p**: ~30 fps
- **1080p**: ~30 fps
- **Lower resolutions**: ~15-30 fps

Return from the callback quickly to avoid dropping frames:
```cpp
void onRawDataFrameReceived(YUVRawDataI420* data) {
    // Fast: Just save to buffer/queue
    frameQueue.push(data);  // Process in separate thread
    
    // Slow: Heavy processing here
    ConvertToRGB(data);     // May drop frames!
    EncodeToH264(data);
    SaveToDisk(data);
}
```

### Memory Usage

**Per frame**:
- 720p (1280x720): 1.38 MB
- 1080p (1920x1080): 3.11 MB

**At 30 fps**:
- 720p: ~41 MB/sec
- 1080p: ~93 MB/sec

Use buffering and separate processing threads for high performance.
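
These figures follow from `width * height * 1.5`, and the same arithmetic can size a buffer. A minimal sketch; the three function names are hypothetical, and the memory budget is whatever your application can spare.

```cpp
#include <cstdint>

// Hypothetical helpers for illustration; sizes are in bytes
uint64_t I420FrameBytes(uint64_t width, uint64_t height) {
    return width * height * 3 / 2;
}

uint64_t BytesPerSecond(uint64_t width, uint64_t height, uint64_t fps) {
    return I420FrameBytes(width, height) * fps;
}

// Number of whole frames that fit in the given memory budget
uint64_t FramesInBudget(uint64_t budgetBytes, uint64_t width, uint64_t height) {
    return budgetBytes / I420FrameBytes(width, height);
}
```

For example, a 100,000,000-byte budget holds 32 frames at 1080p, or about one second of video at 30 fps.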

### Resolution Selection

```cpp
// Lower resolution = less CPU/bandwidth
videoHelper->setRawDataResolution(ZoomSDKResolution_360P);  // Good for analysis

// Higher resolution = better quality
videoHelper->setRawDataResolution(ZoomSDKResolution_1080P); // Good for recording
```

---

## Unsubscribing and Cleanup

### Stop Capturing Video

```cpp
// Unsubscribe from video stream
if (videoHelper) {
    videoHelper->unSubscribe(userId, RAW_DATA_TYPE_VIDEO);
}

// Stop raw recording
if (recordingCtrl) {
    recordingCtrl->StopRawRecording();
}
```

### Cleanup

```cpp
// Renderer delegate is automatically deleted by SDK
// Don't call delete on videoDelegate yourself!

// Just null out the pointer
videoHelper = nullptr;
videoDelegate = nullptr;
```
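
Teardown runs in the reverse order of setup (unsubscribe, then stop recording), and early `return` statements make it easy to skip a step. One way to enforce the order is a small RAII stack; `CleanupStack` is a hypothetical helper, not an SDK class.

```cpp
#include <functional>
#include <utility>
#include <vector>

// Hypothetical helper: runs registered actions in reverse order on destruction
class CleanupStack {
public:
    CleanupStack() = default;
    CleanupStack(const CleanupStack&) = delete;
    CleanupStack& operator=(const CleanupStack&) = delete;
    ~CleanupStack() { RunAll(); }

    void Push(std::function<void()> action) { actions_.push_back(std::move(action)); }

    // Safe to call more than once; each action runs a single time
    void RunAll() {
        while (!actions_.empty()) {
            std::function<void()> action = std::move(actions_.back());
            actions_.pop_back();
            action();
        }
    }

private:
    std::vector<std::function<void()>> actions_;
};
```

Push a lambda that calls `StopRawRecording()` right after recording starts, and one that unsubscribes right after `subscribe()` succeeds.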

---

## Audio Raw Data

Audio is available in **PCM format** through separate callbacks:

### Set Up Audio Raw Data

```cpp
class ZoomAudioRawDataDelegate : public IZoomSDKAudioRawDataDelegate {
public:
    // Called for each participant's audio (no support for telephone participants)
    void onOneWayAudioRawDataReceived(AudioRawData* data_, uint32_t node_id) override {
        // Process individual participant's audio
        std::cout << "[AUDIO] Received audio from user: " << node_id << std::endl;
    }
    
    // Called for mixed meeting audio (what all participants hear)
    void onMixedAudioRawDataReceived(AudioRawData* data_) override {
        // Process mixed audio from all participants
        SavePCMData(data_);  // Placeholder for your own code
    }
    
    // ... other IZoomSDKAudioRawDataDelegate methods
};

// Subscribe to audio
IZoomSDKAudioRawDataHelper* audioHelper = GetAudioRawdataHelper();
if (audioHelper) {
    ZoomAudioRawDataDelegate* audioDelegate = new ZoomAudioRawDataDelegate();
    audioHelper->subscribe(audioDelegate);
}
```

**The two main audio callbacks**:
- `onOneWayAudioRawDataReceived`: Individual participant audio (excludes phone participants)
- `onMixedAudioRawDataReceived`: Combined meeting audio (what you'd hear in the meeting)
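
Raw PCM has no header, so most players need a WAV wrapper. A minimal sketch of the standard 44-byte header, assuming 16-bit little-endian samples (confirm the sample format, rate, and channel count for your SDK version); `MakeWavHeader` is a hypothetical helper.

```cpp
#include <cstdint>
#include <vector>

// Appends the lowest `bytes` bytes of `value` in little-endian order
static void PutLE(std::vector<uint8_t>& out, uint32_t value, int bytes) {
    for (int i = 0; i < bytes; ++i) out.push_back(static_cast<uint8_t>(value >> (8 * i)));
}

static void PutTag(std::vector<uint8_t>& out, const char* tag) {
    out.insert(out.end(), tag, tag + 4);
}

// Hypothetical helper. Assumption: samples are 16-bit little-endian PCM.
std::vector<uint8_t> MakeWavHeader(uint32_t dataBytes, uint32_t sampleRate, uint16_t channels) {
    const uint32_t bitsPerSample = 16;
    const uint32_t blockAlign = channels * bitsPerSample / 8;
    std::vector<uint8_t> header;
    PutTag(header, "RIFF");
    PutLE(header, 36 + dataBytes, 4);           // File size minus 8
    PutTag(header, "WAVE");
    PutTag(header, "fmt ");
    PutLE(header, 16, 4);                       // fmt chunk size
    PutLE(header, 1, 2);                        // Format 1 = PCM
    PutLE(header, channels, 2);
    PutLE(header, sampleRate, 4);
    PutLE(header, sampleRate * blockAlign, 4);  // Byte rate
    PutLE(header, blockAlign, 2);
    PutLE(header, bitsPerSample, 2);
    PutTag(header, "data");
    PutLE(header, dataBytes, 4);
    return header;
}
```

Since the total size is only known at the end, a common approach is to write a placeholder header, append samples, then seek back and rewrite it.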

---

## Screen Share Raw Data

You can also capture screen share data (separate from video):

```cpp
// Subscribe to share data instead of video
videoHelper->subscribe(userId, RAW_DATA_TYPE_SHARE);
```

The same `IZoomSDKRendererDelegate::onRawDataFrameReceived()` callback is used, but you'll receive share content instead of camera video.

---

## Alpha Channel Mode (Background Removal)

Meeting hosts with a raw streaming token can enable **alpha channel mode**, which provides a mask to remove participant backgrounds. This is useful for rendering meeting participants in custom virtual environments.

### Requirements
- You must be the meeting host and hold a raw streaming token
- You must be capturing raw data, since the mask is delivered with each raw frame

### Check and Enable Alpha Channel

```cpp
IMeetingVideoController* videoCtrl = meetingService->GetMeetingVideoController();

// Check if alpha channel mode can be enabled
if (videoCtrl->CanEnableAlphaChannelMode()) {
    // Enable alpha channel mode
    SDKError err = videoCtrl->EnableAlphaChannelMode(true);
    if (err == SDKERR_SUCCESS) {
        std::cout << "[ALPHA] Alpha channel mode enabled" << std::endl;
    }
}

// Check if currently enabled
bool isEnabled = videoCtrl->IsAlphaChannelModeEnabled();
std::cout << "[ALPHA] Alpha mode active: " << (isEnabled ? "yes" : "no") << std::endl;
```

### Listen for Alpha Mode Changes

Implement `IMeetingVideoCtrlEvent` callback:

```cpp
class VideoCtrlEventListener : public IMeetingVideoCtrlEvent {
public:
    void onVideoAlphaChannelStatusChanged(bool isAlphaModeOn) override {
        std::cout << "[ALPHA] Alpha channel mode: " 
                  << (isAlphaModeOn ? "ON" : "OFF") << std::endl;
    }
    
    // ... other IMeetingVideoCtrlEvent methods
};
```

### Access Alpha Data in Raw Frames

When alpha channel mode is enabled, `GetAlphaBuffer()` and `GetAlphaBufferLen()` on `YUVRawDataI420` return the mask for the frame:

```cpp
void onRawDataFrameReceived(YUVRawDataI420* data) override {
    // Get standard YUV data
    char* yBuffer = data->GetYBuffer();
    char* uBuffer = data->GetUBuffer();
    char* vBuffer = data->GetVBuffer();
    
    // Get alpha mask (only available when alpha mode is enabled)
    char* alphaBuffer = data->GetAlphaBuffer();
    unsigned int alphaLen = data->GetAlphaBufferLen();
    
    if (alphaBuffer != nullptr && alphaLen > 0) {
        // Alpha mask is available!
        // Use it to remove background from video frame
        ProcessWithAlphaMask(data, alphaBuffer, alphaLen);
    } else {
        // No alpha data (alpha mode not enabled or not available)
        ProcessNormalFrame(data);
    }
}
```

### Alpha Mask Format

The alpha buffer contains a grayscale mask where:
- **White (255)** = Foreground (participant's body)
- **Black (0)** = Background (to be removed)
- **Gray values** = Edge blending
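
With this mask, background replacement is ordinary alpha blending per sample. A minimal sketch for the Y plane, assuming the mask holds one byte per pixel at the same size as Y (compare `alphaLen` with `width * height` before relying on this); `BlendLuma` is a hypothetical helper.

```cpp
#include <cstddef>
#include <cstdint>
#include <vector>

// Hypothetical helper. Assumption: foreground, background, and alpha all hold `count` bytes.
std::vector<uint8_t> BlendLuma(const uint8_t* foreground, const uint8_t* background,
                               const uint8_t* alpha, size_t count) {
    std::vector<uint8_t> out(count);
    for (size_t i = 0; i < count; ++i) {
        const int a = alpha[i];  // 255 keeps the participant, 0 keeps the new background
        // Adding 127 rounds the division to the nearest integer
        out[i] = static_cast<uint8_t>((foreground[i] * a + background[i] * (255 - a) + 127) / 255);
    }
    return out;
}
```

U and V can be blended the same way after downsampling the mask by 2 in each direction.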

### Use Cases

1. **Custom Virtual Backgrounds**: Replace participant backgrounds with custom scenes
2. **Mixed Reality**: Render participants in 3D virtual environments
3. **Green Screen Alternative**: Remove backgrounds without physical green screen
4. **Video Compositing**: Layer participants over other content

---

## Important Performance Note

From official documentation:
> **Do not perform heavy operations from within the raw data callbacks.** This may cause delayed or lost data.

**Recommended pattern**:
```cpp
void onRawDataFrameReceived(YUVRawDataI420* data) {
    // Fast: Copy to queue and return immediately
    Frame copy;
    copy.width = data->GetStreamWidth();
    copy.height = data->GetStreamHeight();
    memcpy(copy.buffer, data->GetYBuffer(), data->GetBufferLen());
    frameQueue.enqueue(copy);  // Let separate thread process
    
    // DON'T: Heavy processing here
    // EncodeH264(data);  // Blocks callback!
    // SaveToNetwork(data);  // Too slow!
}
```
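
The `frameQueue` in this pattern must be thread-safe, and bounding it keeps memory from growing when the worker falls behind. A minimal sketch that drops the oldest frame when full; `BoundedFrameQueue` and its drop policy are assumptions, not part of the SDK.

```cpp
#include <condition_variable>
#include <cstddef>
#include <deque>
#include <mutex>
#include <utility>

// Hypothetical helper. Assumption: capacity is at least 1.
template <typename T>
class BoundedFrameQueue {
public:
    explicit BoundedFrameQueue(size_t capacity) : capacity_(capacity) {}

    // Called from the SDK callback; never waits for the worker to free space
    void enqueue(T item) {
        {
            std::lock_guard<std::mutex> lock(mutex_);
            if (items_.size() >= capacity_) {
                items_.pop_front();  // Drop the oldest frame
                ++dropped_;
            }
            items_.push_back(std::move(item));
        }
        ready_.notify_one();
    }

    // Called from the worker; returns false once closed and drained
    bool dequeue(T& out) {
        std::unique_lock<std::mutex> lock(mutex_);
        ready_.wait(lock, [this] { return closed_ || !items_.empty(); });
        if (items_.empty()) return false;
        out = std::move(items_.front());
        items_.pop_front();
        return true;
    }

    void close() {
        {
            std::lock_guard<std::mutex> lock(mutex_);
            closed_ = true;
        }
        ready_.notify_all();
    }

    size_t dropped() const {
        std::lock_guard<std::mutex> lock(mutex_);
        return dropped_;
    }

private:
    const size_t capacity_;
    mutable std::mutex mutex_;
    std::condition_variable ready_;
    std::deque<T> items_;
    size_t dropped_ = 0;
    bool closed_ = false;
};
```

The worker thread loops on `while (frameQueue.dequeue(frame))`, and `close()` ends that loop at shutdown. Dropping the oldest frame favors low latency; for archival recording, a larger capacity may be the better trade-off.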

---

## Troubleshooting

### No Frames Received

**Checklist**:
- [ ] Called `StartRawRecording()` or `StartRawLiveStream()` BEFORE subscribing
- [ ] Waited ~500ms after starting before subscribing
- [ ] User ID is valid (not 0, exists in participant list)
- [ ] User has their video turned on
- [ ] Subscribed to correct data type (`RAW_DATA_TYPE_VIDEO`)
- [ ] Renderer delegate implements `onRawDataFrameReceived()` correctly
- [ ] You have the required permissions (host/co-host or granted permission)

**Test**: Subscribe to your own video stream first (easier to control)

### Frames Look Corrupted

**Checklist**:
- [ ] Using YUV420 (I420) format, not RGB
- [ ] Buffer size is `width * height * 1.5` bytes
- [ ] Writing/reading planes in correct order: Y, U, V
- [ ] U and V planes are quarter size each, not half size
- [ ] Handling rotation correctly

**Test**: Save raw YUV and play with ffplay to verify format
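
A quick sanity check before playback is whether the file size is a whole number of frames at the expected resolution. A minimal sketch; `IsWholeNumberOfFrames` is a hypothetical helper that assumes even dimensions and a single resolution per file.

```cpp
#include <cstdint>

// Hypothetical helper. Assumption: even dimensions, one resolution per file.
bool IsWholeNumberOfFrames(uint64_t fileBytes, uint64_t width, uint64_t height) {
    const uint64_t frameBytes = width * height * 3 / 2;  // Y + U + V
    return frameBytes > 0 && fileBytes > 0 && fileBytes % frameBytes == 0;
}
```

A `false` result points to a wrong size or a partial write. A `true` result is not proof: nine 720p frames occupy exactly as many bytes as four 1080p frames.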

### Performance Issues / Dropped Frames

**Solutions**:
- Lower resolution: `setRawDataResolution(ZoomSDKResolution_360P)`
- Process frames in a separate thread
- Hand frames to that thread through a queue or buffer
- Skip frames if processing is slow (process every 2nd or 3rd frame)
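
Frame skipping only needs a counter at the top of the callback. A minimal sketch; `FrameSampler` is a hypothetical helper and assumes it is called from one thread at a time.

```cpp
#include <cstdint>

// Hypothetical helper: keeps one frame out of every `interval` frames
class FrameSampler {
public:
    explicit FrameSampler(uint64_t interval) : interval_(interval == 0 ? 1 : interval) {}

    // Assumption: not called concurrently. Returns true for frames 0, N, 2N, ...
    bool ShouldProcess() { return counter_++ % interval_ == 0; }

private:
    uint64_t interval_;
    uint64_t counter_ = 0;
};
```

With `FrameSampler sampler(3)` as a delegate member, `if (!sampler.ShouldProcess()) return;` reduces a 30 fps stream to about 10 fps.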

---

## Complete Working Example

See the full working implementation in:
```
C:\tempsdk\zoom-windows-sdk-sample\src\
├── ZoomSDKRendererDelegate.h
├── ZoomSDKRendererDelegate.cpp
└── main.cpp (OnInMeeting function)
```

Key parts to reference:
- Renderer delegate implementation
- Subscription workflow in `OnInMeeting()`
- YUV file saving logic

---

## Related Documentation

- [Authentication Pattern](authentication-pattern.md) - How to join meetings first
- [Windows Message Loop](../troubleshooting/windows-message-loop.md) - Required for callbacks
- [Interface Methods](../references/interface-methods.md) - Required virtual methods
- [Common Issues](../troubleshooting/common-issues.md) - Troubleshooting guide

---

**Last Updated**: Based on Zoom Windows Meeting SDK v6.7.2.26830
