# Send Raw Data (Virtual Camera & Microphone)

Send custom video, audio, and share content into a Zoom meeting through a virtual camera, virtual microphone, or virtual share source. This enables:
- Streaming pre-recorded video files
- AI-generated video/audio
- Custom video effects
- Screen capture injection
- Audio playback into meetings

---

## Overview

The SDK provides three "send" interfaces:
1. **IZoomSDKVideoSource** - Virtual camera (send video)
2. **IZoomSDKVirtualAudioMicEvent** - Virtual microphone (send audio)
3. **IZoomSDKShareSource** - Virtual share source (send screen share)

All follow the same pattern:
1. Implement the interface
2. Pass it during meeting join/start
3. SDK calls your callbacks when ready to send
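
The three steps above can be sketched without the SDK. This is a minimal model of the callback lifecycle: `ISender`, `ISource`, `MySource`, and `FakeHost` are hypothetical stand-ins, not Zoom types, and the exact moment each callback fires in the real SDK may differ.

```cpp
#include <cstddef>
#include <string>

// Hypothetical stand-ins for the SDK's sender and source interfaces.
struct ISender {
    virtual ~ISender() = default;
    virtual bool send(const char* data, std::size_t len) = 0;
};

struct ISource {
    virtual ~ISource() = default;
    virtual void onInitialize(ISender* sender) = 0;
    virtual void onStartSend() = 0;
    virtual void onStopSend() = 0;
    virtual void onUninitialized() = 0;
};

// Step 1: implement the interface.
class MySource : public ISource {
public:
    void onInitialize(ISender* sender) override { sender_ = sender; }
    void onStartSend() override { active_ = true; }
    void onStopSend() override { active_ = false; }
    void onUninitialized() override { active_ = false; sender_ = nullptr; }

    // Forwards data only between onStartSend and onStopSend.
    bool push(const std::string& payload) {
        return active_ && sender_ && sender_->send(payload.data(), payload.size());
    }

private:
    ISender* sender_ = nullptr;
    bool active_ = false;
};

// Hypothetical host that plays the SDK's role and counts received bytes.
class FakeHost : public ISender {
public:
    // Step 2: register the source (assumption: initialization happens here).
    void setExternalSource(ISource* source) {
        source_ = source;
        source_->onInitialize(this);
    }

    // Step 3: the host decides when sending starts and stops.
    void start() { source_->onStartSend(); }
    void stop() { source_->onStopSend(); }

    bool send(const char*, std::size_t len) override {
        bytes_ += len;
        return true;
    }
    std::size_t bytesReceived() const { return bytes_; }

private:
    ISource* source_ = nullptr;
    std::size_t bytes_ = 0;
};
```

Holding a sender is not permission to send: `push` returns `false` until the host calls `start()` and again after it calls `stop()`.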

---

## Send Video (Virtual Camera)

### Interface: IZoomSDKVideoSource

```cpp
#include <rawdata/rawdata_video_source_helper_interface.h>

class ZoomSDKVideoSource : public IZoomSDKVideoSource {
private:
    IZoomSDKVideoSender* video_sender_ = nullptr;
    string video_source_;
    
public:
    ZoomSDKVideoSource(string video_source) : video_source_(video_source) {}
    
    void onInitialize(IZoomSDKVideoSender* sender, 
                      IList<VideoSourceCapability>* support_cap_list, 
                      VideoSourceCapability& suggest_cap) override {
        // Store the sender - you'll use this to send frames
        video_sender_ = sender;
        std::cout << "Video source initialized" << std::endl;
    }
    
    void onPropertyChange(IList<VideoSourceCapability>* support_cap_list,
                          VideoSourceCapability suggest_cap) override {
        // SDK suggests resolution/framerate based on network
        std::cout << "Suggested: " << suggest_cap.width << "x" 
                  << suggest_cap.height << " @ " << suggest_cap.frame << "fps" << std::endl;
    }
    
    void onStartSend() override {
        // SDK is ready - start sending frames in a separate thread
        std::thread([this]() { PlayVideo(); }).detach();
    }
    
    void onStopSend() override {
        // Stop sending frames
        running_ = false;
    }
    
    void onUninitialized() override {
        video_sender_ = nullptr;
    }
    
private:
    bool running_ = false;
    
    void PlayVideo() {
        running_ = true;
        
        // Open video file with OpenCV
        cv::VideoCapture cap(video_source_);
        if (!cap.isOpened()) {
            std::cerr << "Failed to open video: " << video_source_ << std::endl;
            return;
        }
        
        while (running_ && video_sender_) {
            cv::Mat frame;
            if (!cap.read(frame)) {
                cap.set(cv::CAP_PROP_POS_FRAMES, 0);  // Loop video
                continue;
            }
            
            // Convert BGR to YUV420 (I420)
            cv::Mat yuv;
            cv::cvtColor(frame, yuv, cv::COLOR_BGR2YUV_I420);
            
            // Send frame
            char* buffer = (char*)yuv.data;
            int width = frame.cols;
            int height = frame.rows;
            int frameLen = yuv.total() * yuv.elemSize();
            
            SDKError err = video_sender_->sendVideoFrame(buffer, width, height, frameLen, 0);
            if (err != SDKERR_SUCCESS) {
                std::cerr << "sendVideoFrame failed: " << err << std::endl;
            }
            
            // Control framerate (e.g., 30fps = 33ms per frame)
            std::this_thread::sleep_for(std::chrono::milliseconds(33));
        }
    }
};
```
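
The fixed `sleep_for(33ms)` above ignores the time spent decoding and converting each frame, so the real rate falls below 30fps. One way to avoid that drift is to sleep until an absolute deadline. This is a minimal sketch; `FramePacer` is a hypothetical helper, not an SDK class, and it assumes `fps` is positive.

```cpp
#include <chrono>
#include <thread>

// Hypothetical helper: paces a loop against absolute deadlines.
class FramePacer {
public:
    using Clock = std::chrono::steady_clock;

    // Assumption: fps > 0.
    explicit FramePacer(int fps)
        : interval_(1000000 / fps), next_(Clock::now()) {}

    // Call once per frame, after sending it.
    void wait() {
        next_ += interval_;
        const auto now = Clock::now();
        if (next_ < now) {
            next_ = now;  // Running late: resync instead of bursting frames to catch up
            return;
        }
        std::this_thread::sleep_until(next_);
    }

    std::chrono::microseconds interval() const { return interval_; }

private:
    std::chrono::microseconds interval_;
    Clock::time_point next_;
};
```

To use it, construct `FramePacer pacer(30);` before the loop and call `pacer.wait()` in place of the `sleep_for` line.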

### Register Virtual Camera

```cpp
// Create your video source
ZoomSDKVideoSource* videoSource = new ZoomSDKVideoSource("my_video.mp4");

// Get the raw data helper
IZoomSDKVideoSourceHelper* videoSourceHelper = GetRawdataVideoSourceHelper();

// Set as external video source
videoSourceHelper->setExternalVideoSource(videoSource);

// Join meeting - your video will be the "camera"
meetingService->Join(joinParam);
```

### Frame Format: YUV420 (I420)

```
YUV420 Layout (1920x1080 example):
┌────────────────────────┐
│         Y plane        │  1920 x 1080 = 2,073,600 bytes
│      (luminance)       │
├────────────────────────┤
│    U plane (Cb)        │  960 x 540 = 518,400 bytes
├────────────────────────┤
│    V plane (Cr)        │  960 x 540 = 518,400 bytes
└────────────────────────┘
Total: width * height * 1.5 = 3,110,400 bytes
```
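
The layout above translates directly into plane sizes and offsets, which is useful for checking the `frameLen` you pass to `sendVideoFrame`. A minimal sketch, assuming tightly packed planes (no row padding) and even dimensions; `I420Layout` and `ComputeI420Layout` are hypothetical names.

```cpp
#include <cstddef>
#include <stdexcept>

// Hypothetical helper type: sizes and offsets in bytes.
struct I420Layout {
    std::size_t ySize;    // One luma byte per pixel
    std::size_t uvSize;   // Size of U and of V (one byte per 2x2 block each)
    std::size_t uOffset;  // U starts right after Y
    std::size_t vOffset;  // V starts right after U
    std::size_t total;    // width * height * 1.5
};

// Assumption: planes are tightly packed (stride == width).
I420Layout ComputeI420Layout(int width, int height) {
    if (width <= 0 || height <= 0 || width % 2 != 0 || height % 2 != 0) {
        throw std::invalid_argument("I420 needs positive, even dimensions");
    }
    const std::size_t w = static_cast<std::size_t>(width);
    const std::size_t h = static_cast<std::size_t>(height);
    const std::size_t y = w * h;
    const std::size_t uv = (w / 2) * (h / 2);
    return {y, uv, y, y + uv, y + 2 * uv};
}
```

For 1920x1080 this gives a U offset of 2,073,600, a V offset of 2,592,000, and the 3,110,400-byte total from the diagram.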

---

## Send Audio (Virtual Microphone)

### Interface: IZoomSDKVirtualAudioMicEvent

```cpp
#include <rawdata/rawdata_audio_helper_interface.h>

class ZoomSDKVirtualAudioMic : public IZoomSDKVirtualAudioMicEvent {
private:
    IZoomSDKAudioRawDataSender* audio_sender_ = nullptr;
    string audio_source_;
    bool running_ = false;
    
public:
    ZoomSDKVirtualAudioMic(string audio_source) : audio_source_(audio_source) {}
    
    void onMicInitialize(IZoomSDKAudioRawDataSender* pSender) override {
        audio_sender_ = pSender;
        std::cout << "Virtual mic initialized" << std::endl;
    }
    
    void onMicStartSend() override {
        // SDK is ready - start sending audio
        std::thread([this]() { PlayAudio(); }).detach();
    }
    
    void onMicStopSend() override {
        running_ = false;
    }
    
    void onMicUninitialized() override {
        audio_sender_ = nullptr;
    }
    
private:
    void PlayAudio() {
        running_ = true;
        
        // Open WAV file
        std::ifstream file(audio_source_, std::ios::binary);
        if (!file.is_open()) {
            std::cerr << "Failed to open audio: " << audio_source_ << std::endl;
            return;
        }
        
        // Skip WAV header (44 bytes for standard WAV)
        file.seekg(44, std::ios::beg);
        
        // Audio parameters (must match your WAV file!)
        const int sampleRate = 48000;  // 48kHz
        const size_t chunkSize = 640;  // Send in 640-byte chunks
        
        std::vector<char> buffer(chunkSize);
        
        while (running_ && audio_sender_ && file.good()) {
            file.read(buffer.data(), chunkSize);
            std::streamsize bytesRead = file.gcount();
            
            if (bytesRead > 0) {
                // Send audio chunk
                SDKError err = audio_sender_->send(
                    buffer.data(), 
                    bytesRead, 
                    sampleRate,
                    ZoomSDKAudioChannel_Mono  // or ZoomSDKAudioChannel_Stereo
                );
                
                if (err != SDKERR_SUCCESS) {
                    std::cerr << "send audio failed: " << err << std::endl;
                }
            }
            
            // Control timing based on sample rate and chunk size
            // 640 bytes / 2 (16-bit) / 48000 Hz = ~6.67ms
            std::this_thread::sleep_for(std::chrono::microseconds(6667));
        }
        
        file.close();
    }
};
```
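
The 6667 µs delay above is only right for 640-byte chunks of 48kHz mono audio. A minimal sketch of the general arithmetic, assuming 16-bit samples with channels interleaved; `ChunkDurationUs` and `ChunkBytes` are hypothetical helpers.

```cpp
#include <cstddef>

constexpr int kBytesPerSample = 2;  // 16-bit PCM

// Hypothetical helper: playback time of a chunk, rounded to the nearest microsecond.
long long ChunkDurationUs(std::size_t bytes, int sampleRate, int channels) {
    // One sample frame holds one sample for each channel.
    const long long frames = static_cast<long long>(bytes) / (kBytesPerSample * channels);
    return (frames * 1000000LL + sampleRate / 2) / sampleRate;
}

// Hypothetical helper: bytes needed to cover `ms` milliseconds of audio.
std::size_t ChunkBytes(int ms, int sampleRate, int channels) {
    const long long frames = static_cast<long long>(sampleRate) * ms / 1000;
    return static_cast<std::size_t>(frames * channels * kBytesPerSample);
}
```

The same 640 bytes last 6667 µs at 48kHz mono, 3333 µs at 48kHz stereo, and 20000 µs at 16kHz mono, so recompute the delay whenever the rate or channel count changes.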

### Register Virtual Microphone

```cpp
// Create your audio source
ZoomSDKVirtualAudioMic* virtualMic = new ZoomSDKVirtualAudioMic("my_audio.wav");

// Get audio helper
IZoomSDKAudioRawDataHelper* audioHelper = GetAudioRawdataHelper();

// Set as virtual mic
audioHelper->setExternalAudioSource(virtualMic);

// Join meeting - your audio will be the "microphone"
meetingService->Join(joinParam);
```

### Audio Format: PCM 16-bit

```
Required format:
- Encoding: PCM (signed 16-bit little-endian)
- Sample rates: 8000, 16000, 32000, 44100, or 48000 Hz
- Channels: Mono (1) or Stereo (2)

WAV File Structure:
┌──────────────────┐
│  RIFF Header     │  44 bytes in a canonical PCM WAV, more if extra chunks exist (skip this)
├──────────────────┤
│  Audio Data      │  PCM samples
│  (16-bit signed) │
└──────────────────┘
```
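
A fixed 44-byte skip breaks on WAV files that carry extra chunks (such as `LIST` metadata) before the audio, and it leaves the sample rate hard-coded. One alternative is to walk the RIFF chunks and read the format from the file. This is a sketch for plain PCM (format tag 1) loaded fully into memory; `WavInfo`, `ReadLE`, and `ParseWav` are hypothetical names.

```cpp
#include <cstddef>
#include <cstdint>
#include <cstring>
#include <stdexcept>
#include <vector>

// Hypothetical result type.
struct WavInfo {
    int channels = 0;
    int sampleRate = 0;
    std::size_t dataOffset = 0;  // Where the PCM samples start
    std::size_t dataSize = 0;    // PCM length in bytes
};

// Reads an n-byte little-endian integer; at() throws on a truncated file.
static std::uint32_t ReadLE(const std::vector<unsigned char>& b, std::size_t pos, int n) {
    std::uint32_t v = 0;
    for (int i = 0; i < n; ++i) {
        v |= static_cast<std::uint32_t>(b.at(pos + i)) << (8 * i);
    }
    return v;
}

// Assumption: only 16-bit PCM with format tag 1 is accepted.
WavInfo ParseWav(const std::vector<unsigned char>& b) {
    if (b.size() < 12 || std::memcmp(b.data(), "RIFF", 4) != 0 ||
        std::memcmp(b.data() + 8, "WAVE", 4) != 0) {
        throw std::runtime_error("not a RIFF/WAVE file");
    }
    WavInfo info;
    bool haveFmt = false;
    std::size_t pos = 12;  // First chunk follows "RIFF", size, "WAVE"
    while (pos + 8 <= b.size()) {
        const std::size_t size = ReadLE(b, pos + 4, 4);
        const std::size_t body = pos + 8;
        if (std::memcmp(&b[pos], "fmt ", 4) == 0) {
            if (ReadLE(b, body, 2) != 1 || ReadLE(b, body + 14, 2) != 16) {
                throw std::runtime_error("expected 16-bit PCM");
            }
            info.channels = static_cast<int>(ReadLE(b, body + 2, 2));
            info.sampleRate = static_cast<int>(ReadLE(b, body + 4, 4));
            haveFmt = true;
        } else if (std::memcmp(&b[pos], "data", 4) == 0) {
            if (!haveFmt || size > b.size() - body) {
                throw std::runtime_error("malformed data chunk");
            }
            info.dataOffset = body;
            info.dataSize = size;
            return info;
        }
        pos = body + size + (size & 1);  // Chunks are padded to an even length
    }
    throw std::runtime_error("no data chunk");
}
```

Start reading at `dataOffset`, stop after `dataSize` bytes, and pass `sampleRate` and the matching channel value to `send`. Files that use the extensible format tag are rejected by this sketch.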

---

## Send Share Screen (Virtual Share)

### Interface: IZoomSDKShareSource

```cpp
#include <rawdata/rawdata_share_source_helper_interface.h>

class ZoomSDKShareSource : public IZoomSDKShareSource {
private:
    IZoomSDKShareSender* share_sender_ = nullptr;
    
public:
    void onShareSendStarted(IZoomSDKShareSender* pSender) override {
        share_sender_ = pSender;
        std::thread([this]() { SendShareFrames(); }).detach();
    }
    
    void onShareSendStopped() override {
        share_sender_ = nullptr;
    }
    
private:
    void SendShareFrames() {
        while (share_sender_) {
            // Capture or generate your share content
            cv::Mat frame = CaptureMyContent();
            
            // Convert to YUV420
            cv::Mat yuv;
            cv::cvtColor(frame, yuv, cv::COLOR_BGR2YUV_I420);
            
            char* buffer = (char*)yuv.data;
            int width = frame.cols;
            int height = frame.rows;
            int frameLen = yuv.total() * yuv.elemSize();
            
            share_sender_->sendShareFrame(buffer, width, height, frameLen);
            
            std::this_thread::sleep_for(std::chrono::milliseconds(33));
        }
    }
};
```
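
`CaptureMyContent()` is left for you to write. To test the share path before real content exists, you can generate I420 frames directly and skip the OpenCV conversion. A minimal sketch, assuming even dimensions; `MakeTestFrameI420`, the bar width, and the step size are hypothetical choices.

```cpp
#include <cstddef>
#include <vector>

// Hypothetical helper: dark I420 frame with a bright vertical bar that moves with `tick`.
// Assumption: width and height are positive and even, and tick >= 0.
std::vector<char> MakeTestFrameI420(int width, int height, int tick) {
    const std::size_t ySize = static_cast<std::size_t>(width) * height;

    // Fill everything with 128; for U and V this means "no color".
    std::vector<char> buf(ySize * 3 / 2, static_cast<char>(128));

    const int barWidth = 16;                  // Bar width in pixels
    const int barStart = (tick * 4) % width;  // Moves 4 pixels per tick
    for (int y = 0; y < height; ++y) {
        for (int x = 0; x < width; ++x) {
            // Modulo wraps the bar around the right edge.
            const bool inBar = (x - barStart + width) % width < barWidth;
            buf[static_cast<std::size_t>(y) * width + x] =
                static_cast<char>(inBar ? 235 : 16);
        }
    }
    return buf;
}
```

Pass `buf.data()` and `static_cast<int>(buf.size())` to `sendShareFrame` with an incrementing `tick`. A moving bar makes frozen or dropped frames easy to spot on the receiving side.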

### Start Virtual Share

```cpp
// Get share helper
IMeetingShareController* shareCtrl = meetingService->GetMeetingShareController();

// Create share source
ZoomSDKShareSource* shareSource = new ZoomSDKShareSource();

// Start sharing with your source
shareCtrl->StartShareWithPreviewEnabled(shareSource);
```

---

## Complete Example: Video Bot

```cpp
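#include <windows.h>
#include <zoom_sdk.h>
#include <auth_service_interface.h>
#include <meeting_service_interface.h>
#include <rawdata/zoom_rawdata_api.h>
#include <rawdata/rawdata_video_source_helper_interface.h>
#include <opencv2/opencv.hpp>
#include <iostream>
#include <thread>

// Also include your own classes (not part of the SDK): ZoomSDKVideoSource from the
// Send Video section, plus AuthServiceEventListener and MeetingServiceEventListener,
// which invoke the callback passed to their constructor.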

using namespace ZOOMSDK;

// Global references
IMeetingService* meetingService = nullptr;
IAuthService* authService = nullptr;
ZoomSDKVideoSource* videoSource = nullptr;

void onInMeeting() {
    std::cout << "In meeting - video source active!" << std::endl;
}

void JoinMeeting() {
    CreateMeetingService(&meetingService);
    
    // Create video source BEFORE joining
    videoSource = new ZoomSDKVideoSource("Big_Buck_Bunny.mp4");
    IZoomSDKVideoSourceHelper* helper = GetRawdataVideoSourceHelper();
    helper->setExternalVideoSource(videoSource);
    
    // Configure join parameters
    JoinParam joinParam;
    joinParam.userType = SDK_UT_WITHOUT_LOGIN;
    
    JoinParam4WithoutLogin& params = joinParam.param.withoutloginuserJoin;
    params.meetingNumber = 1234567890;
    params.psw = L"password";
    params.userName = L"Video Bot";
    params.isVideoOff = false;  // Video ON to use virtual camera
    params.isAudioOff = true;
    
    meetingService->SetEvent(new MeetingServiceEventListener(&onInMeeting));
    meetingService->Join(joinParam);
}

void SDKAuth() {
    CreateAuthService(&authService);
    authService->SetEvent(new AuthServiceEventListener(&JoinMeeting));
    
    AuthContext ctx;
    ctx.jwt_token = L"your_jwt_token";
    authService->SDKAuth(ctx);
}

int main() {
    // Initialize
    InitParam initParam;
    initParam.strWebDomain = L"https://zoom.us";
    InitSDK(initParam);
    
    // Start auth flow
    SDKAuth();
    
    // Message loop
    MSG msg;
    while (GetMessage(&msg, nullptr, 0, 0)) {
        TranslateMessage(&msg);
        DispatchMessage(&msg);
    }
    
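    // Cleanup: destroy the services before shutting down the SDK
    if (meetingService) DestroyMeetingService(meetingService);
    if (authService) DestroyAuthService(authService);
    CleanUPSDK();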
    return 0;
}
```

---

## Key Patterns

### 1. Threading is Required

A send loop inside a callback never returns control to the SDK and blocks it. Always run the loop on a separate thread:

```cpp
void onStartSend() override {
    std::thread([this]() { SendFrames(); }).detach();
}
```
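
Once a second thread exists, it shares the sender pointer with the SDK callbacks, and the pointer can be cleared in the middle of a send. One way to guard against that is to hold a lock across both the null check and the call. This is a sketch; `SenderSlot` is a hypothetical helper, and it assumes the SDK's send call does not wait on the thread that delivers callbacks (otherwise the lock could deadlock).

```cpp
#include <mutex>

// Hypothetical helper: a mutex-guarded, non-owning pointer to a sender.
template <typename Sender>
class SenderSlot {
public:
    // Call from SDK callbacks; set(nullptr) waits for any in-flight send to finish.
    void set(Sender* sender) {
        std::lock_guard<std::mutex> lock(mutex_);
        sender_ = sender;
    }

    // Call from the send thread; returns false if no sender is set.
    // Assumption: fn does not block on the callback thread.
    template <typename Fn>
    bool with(Fn fn) {
        std::lock_guard<std::mutex> lock(mutex_);
        if (!sender_) return false;
        fn(*sender_);
        return true;
    }

private:
    std::mutex mutex_;
    Sender* sender_ = nullptr;
};
```

With `SenderSlot<IZoomSDKVideoSender>`, `onInitialize` calls `set(sender)`, `onUninitialized` calls `set(nullptr)`, and the loop exits when `with(...)` returns `false`.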

### 2. Match Frame Rate to Network

The SDK passes a suggested resolution and frame rate to `onInitialize` and updates them through `onPropertyChange`. Store the suggested values and apply them in your send loop:

```cpp
void onPropertyChange(IList<VideoSourceCapability>* caps, VideoSourceCapability suggest) override {
    target_width_ = suggest.width;
    target_height_ = suggest.height;
    target_fps_ = suggest.frame;
}
```
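
Storing the suggestion has no effect until the send loop uses it. A minimal sketch of turning it into an output size and a frame interval, assuming you want to keep the aspect ratio and never upscale; `FrameSize`, `FitWithin`, `FrameInterval`, and the 30fps fallback are hypothetical choices.

```cpp
#include <chrono>

// Hypothetical helper type.
struct FrameSize {
    int width;
    int height;
};

// Shrinks src to fit inside limit, keeping the aspect ratio (never upscales).
// Assumption: all dimensions are positive.
FrameSize FitWithin(FrameSize src, FrameSize limit) {
    long long w = src.width;
    long long h = src.height;
    if (w > limit.width) {
        h = h * limit.width / w;
        w = limit.width;
    }
    if (h > limit.height) {
        w = w * limit.height / h;
        h = limit.height;
    }
    // Round down to even values for I420.
    return {static_cast<int>(w) & ~1, static_cast<int>(h) & ~1};
}

// Time between frames; falls back to 30fps (an assumed default) if fps is 0.
std::chrono::microseconds FrameInterval(unsigned int fps) {
    return std::chrono::microseconds(1000000 / (fps > 0 ? fps : 30));
}
```

Resize each frame with `cv::resize` to the returned size before converting to I420. A 1920x1080 source with a 1280x720 suggestion becomes 1280x720, while a 1080x1920 portrait source becomes 404x720.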

### 3. Handle Stop/Restart Gracefully

```cpp
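std::atomic<bool> running_{false};  // Needs <atomic>; shared by callbacks and the send thread

void onStopSend() override {
    running_ = false;  // Signal thread to stop
}

void onStartSend() override {
    running_ = true;   // Set before launching so the loop sees it
    std::thread([this]() { SendLoop(); }).detach();
}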
```
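
With a detached thread, a quick stop followed by a start can set `running_` back to `true` before the old loop notices, leaving two loops sending at once. Joining the old thread avoids this. A sketch under two assumptions: each iteration is short, and the send call never waits on the callback thread. `SendWorker` is a hypothetical helper.

```cpp
#include <atomic>
#include <functional>
#include <thread>

// Hypothetical helper: owns at most one send thread at a time.
// Assumption: Start and Stop are called from one thread, never from the worker itself.
class SendWorker {
public:
    ~SendWorker() { Stop(); }

    // Runs sendOne repeatedly until Stop is called.
    void Start(std::function<void()> sendOne) {
        Stop();  // Make sure any previous loop has fully exited
        running_ = true;
        thread_ = std::thread([this, sendOne]() {
            while (running_) sendOne();
        });
    }

    // Blocks until the current iteration finishes.
    void Stop() {
        running_ = false;
        if (thread_.joinable()) thread_.join();
    }

private:
    std::atomic<bool> running_{false};
    std::thread thread_;
};
```

Call `Start` from `onStartSend` and `Stop` from `onStopSend` and `onUninitialized`. The trade-off is that the stop callback waits for up to one iteration, in exchange for a guarantee that nothing touches the sender afterward.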

### 4. YUV420 Conversion

Using OpenCV:
```cpp
cv::Mat yuv;
cv::cvtColor(bgrFrame, yuv, cv::COLOR_BGR2YUV_I420);
```

Manual conversion (full-range BT.601 coefficients; Y is computed per pixel, U and V once per 2x2 block):
```cpp
// Y = 0.299*R + 0.587*G + 0.114*B
// U = -0.169*R - 0.331*G + 0.500*B + 128
// V = 0.500*R - 0.419*G - 0.081*B + 128
```
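
The formulas above can be applied to a whole frame as follows. This is a minimal, unoptimized sketch, assuming tightly packed 24-bit BGR input with even dimensions and averaging each 2x2 block for chroma; `ToByte` and `BgrToI420` are hypothetical names.

```cpp
#include <cstddef>
#include <vector>

// Clamps to [0, 255] and rounds to the nearest integer.
static unsigned char ToByte(double v) {
    if (v < 0.0) return 0;
    if (v > 255.0) return 255;
    return static_cast<unsigned char>(v + 0.5);
}

// Hypothetical helper. Assumption: packed BGR rows (no padding), even width and height.
std::vector<unsigned char> BgrToI420(const unsigned char* bgr, int width, int height) {
    const std::size_t w = static_cast<std::size_t>(width);
    const std::size_t h = static_cast<std::size_t>(height);
    std::vector<unsigned char> out(w * h * 3 / 2);
    unsigned char* yPlane = out.data();
    unsigned char* uPlane = yPlane + w * h;
    unsigned char* vPlane = uPlane + (w / 2) * (h / 2);

    for (std::size_t by = 0; by < h; by += 2) {
        for (std::size_t bx = 0; bx < w; bx += 2) {
            double r = 0, g = 0, b = 0;
            // Write Y for each pixel in the 2x2 block and sum its channels.
            for (std::size_t dy = 0; dy < 2; ++dy) {
                for (std::size_t dx = 0; dx < 2; ++dx) {
                    const std::size_t i = (by + dy) * w + (bx + dx);
                    const unsigned char* p = bgr + 3 * i;  // p[0]=B, p[1]=G, p[2]=R
                    yPlane[i] = ToByte(0.299 * p[2] + 0.587 * p[1] + 0.114 * p[0]);
                    b += p[0];
                    g += p[1];
                    r += p[2];
                }
            }
            r /= 4;
            g /= 4;
            b /= 4;
            // One U and one V sample per block, from the averaged color.
            const std::size_t c = (by / 2) * (w / 2) + bx / 2;
            uPlane[c] = ToByte(-0.169 * r - 0.331 * g + 0.500 * b + 128);
            vPlane[c] = ToByte(0.500 * r - 0.419 * g - 0.081 * b + 128);
        }
    }
    return out;
}
```

These coefficients produce full-range values (Y from 0 to 255), while OpenCV's `COLOR_BGR2YUV_I420` produces limited-range values (Y from 16 to 235), so the two paths do not give identical bytes. If the picture looks washed out or too contrasty, check which range your SDK version expects.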

---

## Common Issues

| Issue | Cause | Solution |
|-------|-------|----------|
| No video showing | `isVideoOff = true` in join params | Set `isVideoOff = false` |
| Frames not sending | Blocking in callback | Use separate thread |
| Wrong colors | BGR instead of YUV | Convert to YUV420 |
| Choppy video | Wrong timing | Match suggested FPS |
| Audio glitches | Wrong sample rate | Use 48000 Hz |
| Audio silent | Wrong chunk size | Use 640 byte chunks |

---

## Related Documentation

- [Raw Video Capture](raw-video-capture.md) - Receiving video (opposite direction)
- [SDK Architecture Pattern](../concepts/sdk-architecture-pattern.md) - Universal 3-step pattern
- [Authentication Pattern](authentication-pattern.md) - Complete auth workflow

---

## Sample Projects

Local samples demonstrating these concepts:
- `C:\tempsdk\zoom_meetingsdk_windows_rawdatademos\SendVideoRawData\`
- `C:\tempsdk\zoom_meetingsdk_windows_rawdatademos\SendAudioRawData\`
- `C:\tempsdk\zoom_meetingsdk_windows_rawdatademos\SendShareScreenRawData\`
