# Service Quality Monitoring

## Overview

Monitor video, audio, and screen sharing quality during meetings to detect network issues and notify users when their connection becomes unstable. Works with both **Default UI** and **Custom UI**.

---

## Connection Quality Enum

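`GetVideoConnQuality`, `GetAudioConnQuality`, and `GetSharingConnQuality` all return a `ConnectionQuality` value. Values are ordered from worst to best, except `Conn_Quality_Unknown` (value `0`), which means no rating is available rather than poor quality: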

```cpp
enum ConnectionQuality {
    Conn_Quality_Unknown,    // Unknown connection status
    Conn_Quality_Very_Bad,   // Very poor quality
    Conn_Quality_Bad,        // Poor quality
    Conn_Quality_Not_Good,   // Not good quality
    Conn_Quality_Normal,     // Normal quality
    Conn_Quality_Good,       // Good quality
    Conn_Quality_Excellent,  // Excellent quality
};
```
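
Because `Conn_Quality_Unknown` is the first enumerator, a check like `level <= Conn_Quality_Bad` also matches it. Here is a minimal sketch that avoids this, using a local copy of the enum so it compiles without the SDK headers. `IsKnownQuality` and `IsPoorQuality` are hypothetical helper names, not SDK functions.

```cpp
// Local copy of the SDK enum so this sketch compiles without Zoom headers.
enum ConnectionQuality {
    Conn_Quality_Unknown,
    Conn_Quality_Very_Bad,
    Conn_Quality_Bad,
    Conn_Quality_Not_Good,
    Conn_Quality_Normal,
    Conn_Quality_Good,
    Conn_Quality_Excellent,
};

// The pitfall: Unknown (0) compares lower than Bad (2).
static_assert(Conn_Quality_Unknown <= Conn_Quality_Bad,
              "a plain <= check would treat Unknown as poor");

// Hypothetical helper: true when a rating is available.
constexpr bool IsKnownQuality(ConnectionQuality q) {
    return q != Conn_Quality_Unknown;
}

// Hypothetical helper: true only for the two poor ratings.
constexpr bool IsPoorQuality(ConnectionQuality q) {
    return q == Conn_Quality_Very_Bad || q == Conn_Quality_Bad;
}
```

In a real project, delete the local enum and use the one from the SDK headers.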

---

## Video Quality

Get video connection quality for the local user:

```cpp
// Get quality of video YOU ARE SENDING
ConnectionQuality sentQuality = meetingService->GetVideoConnQuality(true);
std::cout << "Sent video quality: " << sentQuality << std::endl;

// Get quality of video YOU ARE RECEIVING
ConnectionQuality receivedQuality = meetingService->GetVideoConnQuality(false);
std::cout << "Received video quality: " << receivedQuality << std::endl;
```

**Requirements**: At least 2 users must be sending or receiving video.
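
To show a single video indicator, you can combine the send and receive ratings into one value. This is a minimal sketch that ignores a `Conn_Quality_Unknown` rating (unknown connection status). `WorseKnownQuality` and `OverallVideoQuality` are hypothetical names, and the enum is a local copy.

```cpp
// Local copy of the SDK enum so this sketch compiles without Zoom headers.
enum ConnectionQuality {
    Conn_Quality_Unknown,
    Conn_Quality_Very_Bad,
    Conn_Quality_Bad,
    Conn_Quality_Not_Good,
    Conn_Quality_Normal,
    Conn_Quality_Good,
    Conn_Quality_Excellent,
};

// Hypothetical helper: returns the worse of two ratings.
// An Unknown rating is skipped, so the other rating wins.
inline ConnectionQuality WorseKnownQuality(ConnectionQuality a, ConnectionQuality b) {
    if (a == Conn_Quality_Unknown) return b;
    if (b == Conn_Quality_Unknown) return a;
    return a < b ? a : b;
}

// Hypothetical helper: works with any type exposing GetVideoConnQuality(bool).
template <typename Service>
ConnectionQuality OverallVideoQuality(Service* service) {
    return WorseKnownQuality(service->GetVideoConnQuality(true),    // sending
                             service->GetVideoConnQuality(false));  // receiving
}
```

Call it as `OverallVideoQuality(meetingService)`. The template parameter also lets you substitute a fake service in unit tests.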

---

## Audio Quality

Get audio connection quality for the local user:

```cpp
// Get quality of audio YOU ARE SENDING
ConnectionQuality sentQuality = meetingService->GetAudioConnQuality(true);
std::cout << "Sent audio quality: " << sentQuality << std::endl;

// Get quality of audio YOU ARE RECEIVING
ConnectionQuality receivedQuality = meetingService->GetAudioConnQuality(false);
std::cout << "Received audio quality: " << receivedQuality << std::endl;
```

**Requirements**: At least 2 users must be actively sending audio.
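
If you poll `GetAudioConnQuality` repeatedly, a single poor sample may not be worth a warning. Here is a minimal sketch that reports only after several poor samples in a row, assuming `Conn_Quality_Unknown` samples should be skipped. `PoorAudioDebouncer` and its `threshold` parameter are hypothetical, and the enum is a local copy.

```cpp
// Local copy of the SDK enum so this sketch compiles without Zoom headers.
enum ConnectionQuality {
    Conn_Quality_Unknown,
    Conn_Quality_Very_Bad,
    Conn_Quality_Bad,
    Conn_Quality_Not_Good,
    Conn_Quality_Normal,
    Conn_Quality_Good,
    Conn_Quality_Excellent,
};

// Hypothetical helper: fires once per run of poor samples.
class PoorAudioDebouncer {
public:
    explicit PoorAudioDebouncer(int threshold) : m_threshold(threshold) {}

    // Returns true only on the sample that completes the poor streak.
    bool Update(ConnectionQuality q) {
        if (q == Conn_Quality_Unknown) return false;  // Assumption: no data, keep streak
        if (q > Conn_Quality_Bad) {                   // Recovered, reset the streak
            m_streak = 0;
            return false;
        }
        if (m_streak >= m_threshold) return false;    // Already reported this streak
        return ++m_streak == m_threshold;
    }

private:
    int m_threshold;
    int m_streak = 0;
};
```

Keep one instance per direction, for example `sendDebouncer.Update(meetingService->GetAudioConnQuality(true))`.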

---

## Screen Share Quality

Get screen sharing connection quality for the local user:

```cpp
// Get quality of screen share YOU ARE SENDING
ConnectionQuality sentQuality = meetingService->GetSharingConnQuality(true);
std::cout << "Sent share quality: " << sentQuality << std::endl;

// Get quality of screen share YOU ARE RECEIVING
ConnectionQuality receivedQuality = meetingService->GetSharingConnQuality(false);
std::cout << "Received share quality: " << receivedQuality << std::endl;
```

**Requirements**: At least 2 users must be in the session, with at least one sharing their screen.
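
The video, audio, and share getters take the same `bool` argument, so they can be read together. This is a minimal sketch that collects all six ratings into one struct. `DirectionalQuality`, `QualitySnapshot`, and `TakeSnapshot` are hypothetical names, and the enum is a local copy.

```cpp
// Local copy of the SDK enum so this sketch compiles without Zoom headers.
enum ConnectionQuality {
    Conn_Quality_Unknown,
    Conn_Quality_Very_Bad,
    Conn_Quality_Bad,
    Conn_Quality_Not_Good,
    Conn_Quality_Normal,
    Conn_Quality_Good,
    Conn_Quality_Excellent,
};

// Hypothetical types, not part of the SDK.
struct DirectionalQuality {
    ConnectionQuality send;
    ConnectionQuality receive;
};

struct QualitySnapshot {
    DirectionalQuality video;
    DirectionalQuality audio;
    DirectionalQuality share;
};

// Hypothetical helper: true = sending, false = receiving.
template <typename Service>
QualitySnapshot TakeSnapshot(Service* service) {
    return QualitySnapshot{
        {service->GetVideoConnQuality(true),   service->GetVideoConnQuality(false)},
        {service->GetAudioConnQuality(true),   service->GetAudioConnQuality(false)},
        {service->GetSharingConnQuality(true), service->GetSharingConnQuality(false)},
    };
}
```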

---

## Real-Time Quality Callback

Get quality updates for ALL users (not just the local user) via the `onUserNetworkStatusChanged` callback. Register the listener with `meetingService->SetEvent(...)` so the SDK can invoke it:

```cpp
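#include <windows.h>
#include <cstdint>
#include <iostream>
#include "meeting_service_interface.h"

using namespace ZOOM_SDK_NAMESPACE;

class MeetingServiceEventListener : public IMeetingServiceEvent {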
public:
    void onUserNetworkStatusChanged(
        MeetingComponentType type,    // What type: audio, video, or share
        ConnectionQuality level,       // Quality level
        unsigned int userId,           // Which user
        bool uplink                    // true=sending, false=receiving
    ) override {
        const char* typeStr = "";
        switch (type) {
            case MeetingComponentType_AUDIO: typeStr = "Audio"; break;
            case MeetingComponentType_VIDEO: typeStr = "Video"; break;
            case MeetingComponentType_SHARE: typeStr = "Share"; break;
            default: typeStr = "Unknown"; break;
        }
        
        std::cout << "[QUALITY] User " << userId 
                  << " " << typeStr 
                  << " " << (uplink ? "send" : "receive")
                  << " quality: " << level << std::endl;
        
        // Alert user if quality is poor
        if (level <= Conn_Quality_Bad) {
            std::cout << "[WARNING] Poor " << typeStr << " quality detected!" << std::endl;
        }
    }
    
    // ... other IMeetingServiceEvent methods
};
```

**MeetingComponentType enum**:

```cpp
enum MeetingComponentType {
    MeetingComponentType_Def = 0,   // Default/unknown
    MeetingComponentType_AUDIO,     // Audio component
    MeetingComponentType_VIDEO,     // Video component
    MeetingComponentType_SHARE,     // Screen share component
};
```
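
The callback reports a separate rating per user, component, and direction. To avoid repeating the same warning, you can remember the last state of each combination and alert only when it turns poor. This is a minimal sketch with local copies of both enums; `NetworkStatusTracker` is a hypothetical class, and skipping `Conn_Quality_Unknown` is an assumption.

```cpp
#include <map>
#include <tuple>

// Local copies of the SDK enums so this sketch compiles without Zoom headers.
enum ConnectionQuality {
    Conn_Quality_Unknown,
    Conn_Quality_Very_Bad,
    Conn_Quality_Bad,
    Conn_Quality_Not_Good,
    Conn_Quality_Normal,
    Conn_Quality_Good,
    Conn_Quality_Excellent,
};

enum MeetingComponentType {
    MeetingComponentType_Def = 0,
    MeetingComponentType_AUDIO,
    MeetingComponentType_VIDEO,
    MeetingComponentType_SHARE,
};

// Hypothetical helper: tracks poor/not-poor state per (user, component, direction).
class NetworkStatusTracker {
public:
    // Returns true only when this stream changes from not-poor to poor.
    bool Update(MeetingComponentType type, ConnectionQuality level,
                unsigned int userId, bool uplink) {
        if (level == Conn_Quality_Unknown) return false;  // Assumption: no data, ignore

        const bool isPoor = level <= Conn_Quality_Bad;    // Safe: Unknown handled above
        bool& wasPoor = m_poor[std::make_tuple(userId, type, uplink)];  // New keys start false
        const bool becamePoor = isPoor && !wasPoor;
        wasPoor = isPoor;
        return becamePoor;
    }

private:
    std::map<std::tuple<unsigned int, MeetingComponentType, bool>, bool> m_poor;
};
```

Forward the four callback arguments to `Update` and show a warning only when it returns `true`.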

---

## Detailed Statistics

Get detailed statistics (latency, packet loss, etc.) via `ISettingService`:

```cpp
// Get setting service
ISettingService* settingService = nullptr;
CreateSettingService(&settingService);

if (settingService) {
    IStatisticSettingContext* statsSettings = settingService->GetStatisticSettings();
    
    if (statsSettings) {
        // Video statistics
        ASVSessionStatisticInfo videoInfo;
        statsSettings->QueryVideoStatisticInfo(videoInfo);
        std::cout << "Video latency: " << videoInfo.latency << "ms" << std::endl;
        std::cout << "Video packet loss: " << videoInfo.packetLossAvg << "%" << std::endl;
        
        // Audio statistics
        ASVSessionStatisticInfo audioInfo;
        statsSettings->QueryAudioStatisticInfo(audioInfo);
        std::cout << "Audio latency: " << audioInfo.latency << "ms" << std::endl;
        
        // Share statistics
        ASVSessionStatisticInfo shareInfo;
        statsSettings->QueryShareStatisticInfo(shareInfo);
        std::cout << "Share latency: " << shareInfo.latency << "ms" << std::endl;
    }
}
```
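
Each query returns one reading, so averaging recent readings can give a steadier signal. Here is a minimal sketch of a fixed-size rolling average. `StatSample` and `StatWindow` are hypothetical types (not SDK structs), and the latency and loss limits are values you choose.

```cpp
#include <cstddef>
#include <deque>

// Hypothetical type: copy the values you need out of the SDK statistics struct.
struct StatSample {
    int latencyMs;
    double packetLossPercent;
};

// Hypothetical helper: rolling average over the most recent samples.
class StatWindow {
public:
    explicit StatWindow(std::size_t capacity) : m_capacity(capacity) {}

    void Add(const StatSample& sample) {
        m_samples.push_back(sample);
        if (m_samples.size() > m_capacity) m_samples.pop_front();  // Drop the oldest
    }

    // Both averages return 0.0 when no samples have been added.
    double AverageLatencyMs() const {
        if (m_samples.empty()) return 0.0;
        double sum = 0.0;
        for (const StatSample& s : m_samples) sum += s.latencyMs;
        return sum / m_samples.size();
    }

    double AverageLossPercent() const {
        if (m_samples.empty()) return 0.0;
        double sum = 0.0;
        for (const StatSample& s : m_samples) sum += s.packetLossPercent;
        return sum / m_samples.size();
    }

    // True if either average exceeds its caller-supplied limit.
    bool IsDegraded(double maxLatencyMs, double maxLossPercent) const {
        return AverageLatencyMs() > maxLatencyMs || AverageLossPercent() > maxLossPercent;
    }

private:
    std::size_t m_capacity;
    std::deque<StatSample> m_samples;
};
```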

---

## Complete Example: Quality Monitor

```cpp
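#include <windows.h>
#include <cstdint>
#include <iostream>
#include "meeting_service_interface.h"

using namespace ZOOM_SDK_NAMESPACE;

class QualityMonitor : public IMeetingServiceEvent {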
public:
    QualityMonitor(IMeetingService* meetingService) 
        : m_meetingService(meetingService) {}
    
    void CheckQuality() {
        // Check video quality
        ConnectionQuality videoSend = m_meetingService->GetVideoConnQuality(true);
        ConnectionQuality videoRecv = m_meetingService->GetVideoConnQuality(false);
        
        // Check audio quality
        ConnectionQuality audioSend = m_meetingService->GetAudioConnQuality(true);
        ConnectionQuality audioRecv = m_meetingService->GetAudioConnQuality(false);
        
        // Log current status
        std::cout << "=== Connection Quality ===" << std::endl;
        std::cout << "Video: Send=" << QualityToString(videoSend) 
                  << ", Recv=" << QualityToString(videoRecv) << std::endl;
        std::cout << "Audio: Send=" << QualityToString(audioSend) 
                  << ", Recv=" << QualityToString(audioRecv) << std::endl;
        
        // Warn if any quality is poor
        if (videoSend <= Conn_Quality_Bad || videoRecv <= Conn_Quality_Bad) {
            std::cout << "[!] Video quality issues detected" << std::endl;
        }
        if (audioSend <= Conn_Quality_Bad || audioRecv <= Conn_Quality_Bad) {
            std::cout << "[!] Audio quality issues detected" << std::endl;
        }
    }
    
    // Real-time callback
    void onUserNetworkStatusChanged(
        MeetingComponentType type,
        ConnectionQuality level,
        unsigned int userId,
        bool uplink
    ) override {
        if (level <= Conn_Quality_Bad) {
            std::cout << "[ALERT] Poor network quality for user " << userId << std::endl;
            // Could trigger UI notification here
        }
    }
    
private:
    IMeetingService* m_meetingService;
    
    const char* QualityToString(ConnectionQuality q) {
        switch (q) {
            case Conn_Quality_Unknown:   return "Unknown";
            case Conn_Quality_Very_Bad:  return "Very Bad";
            case Conn_Quality_Bad:       return "Bad";
            case Conn_Quality_Not_Good:  return "Not Good";
            case Conn_Quality_Normal:    return "Normal";
            case Conn_Quality_Good:      return "Good";
            case Conn_Quality_Excellent: return "Excellent";
            default: return "Unknown";
        }
    }
    
    // ... implement other required IMeetingServiceEvent methods
};
```
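
`CheckQuality()` only runs when you call it. If you call it from a loop or timer that fires often, a small gate can limit how frequently it polls. This is a minimal sketch; `PollGate` is a hypothetical class and the interval is your choice.

```cpp
#include <chrono>

// Hypothetical helper: allows at most one poll per interval.
class PollGate {
public:
    using Clock = std::chrono::steady_clock;

    explicit PollGate(Clock::duration interval) : m_interval(interval) {}

    // Returns true on the first call and whenever the interval has elapsed.
    bool ShouldPoll(Clock::time_point now) {
        if (m_hasPolled && now - m_lastPoll < m_interval) return false;
        m_hasPolled = true;
        m_lastPoll = now;
        return true;
    }

private:
    Clock::duration m_interval;
    Clock::time_point m_lastPoll{};
    bool m_hasPolled = false;
};
```

Typical use: `if (gate.ShouldPoll(PollGate::Clock::now())) monitor.CheckQuality();`. `steady_clock` is used because it is not affected by system time changes.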

---

## Use Cases

1. **User Notifications**: Alert users when their connection quality drops
2. **Adaptive Quality**: Automatically lower video resolution when quality is poor
3. **Debugging**: Log quality metrics for troubleshooting
4. **Analytics**: Track meeting quality metrics for analysis
5. **Bot Health Monitoring**: Ensure the bot has a stable connection before it starts processing
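
The adaptive quality use case can be sketched as a small controller that steps down immediately on a poor rating and steps up only after several good ones, which reduces flapping. `ResolutionStepper`, its tier numbers, and `samplesToStepUp` are hypothetical; mapping a tier to an actual resolution is left to your application. The enum is a local copy.

```cpp
// Local copy of the SDK enum so this sketch compiles without Zoom headers.
enum ConnectionQuality {
    Conn_Quality_Unknown,
    Conn_Quality_Very_Bad,
    Conn_Quality_Bad,
    Conn_Quality_Not_Good,
    Conn_Quality_Normal,
    Conn_Quality_Good,
    Conn_Quality_Excellent,
};

// Hypothetical helper: tier 0 is the lowest resolution, maxTier the highest.
class ResolutionStepper {
public:
    ResolutionStepper(int maxTier, int samplesToStepUp)
        : m_maxTier(maxTier), m_samplesToStepUp(samplesToStepUp), m_tier(maxTier) {}

    // Returns the tier to use after taking this sample into account.
    int Update(ConnectionQuality q) {
        if (q == Conn_Quality_Unknown) return m_tier;  // Assumption: no data, no change

        if (q <= Conn_Quality_Bad) {                   // Poor: step down right away
            m_goodStreak = 0;
            if (m_tier > 0) --m_tier;
        } else if (q >= Conn_Quality_Good) {           // Good: step up after a streak
            if (++m_goodStreak >= m_samplesToStepUp) {
                m_goodStreak = 0;
                if (m_tier < m_maxTier) ++m_tier;
            }
        } else {                                       // Middling: hold and reset streak
            m_goodStreak = 0;
        }
        return m_tier;
    }

private:
    int m_maxTier;
    int m_samplesToStepUp;
    int m_tier;
    int m_goodStreak = 0;
};
```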

---

## Related Documentation

- [Common Issues](../troubleshooting/common-issues.md) - Network error codes
- [Raw Video Capture](raw-video-capture.md) - Video quality affects frame rate
- [Interface Methods](../references/interface-methods.md) - IMeetingServiceEvent methods

---

**Last Updated**: Based on Zoom Windows Meeting SDK v6.7.2.26830
