# Screen Share Raw Data Capture

## Overview

The Meeting SDK can deliver raw screen share frames (YUV420, I420 layout) from participants who are sharing their screen. Share capture uses the same `IZoomSDKRenderer` and `IZoomSDKRendererDelegate` pattern as video capture, but subscribes with `RAW_DATA_TYPE_SHARE` instead of `RAW_DATA_TYPE_VIDEO`.

## Architecture

```
IMeetingService
    ├── GetMeetingShareController() → IMeetingShareController
    │                                      └── GetViewableSharingUserList()
    │
    └── GetMeetingRecordingController() → IMeetingRecordingController
                                               └── StartRawRecording()

createRenderer() → IZoomSDKRenderer
                       ├── subscribe(userId, RAW_DATA_TYPE_SHARE)
                       └── unSubscribe()

IZoomSDKRendererDelegate (your implementation)
    └── onRawDataFrameReceived(YUVRawDataI420*)
```
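
The renderer/delegate relationship in the diagram can be modeled without the SDK. This is a minimal sketch, assuming a renderer forwards only frames that match its current subscription (user and data type). `FakeRenderer`, `FakeDelegate`, `FakeFrame`, `FakeDataType`, and `CountingDelegate` are hypothetical stand-ins, not SDK types.

```cpp
#include <cstdint>

// Hypothetical stand-ins for illustration; none of these types exist in the SDK.
enum class FakeDataType { Video, Share };

struct FakeFrame {
    std::uint32_t userId;
    FakeDataType type;
};

// Plays the role of IZoomSDKRendererDelegate.
class FakeDelegate {
public:
    virtual ~FakeDelegate() = default;
    virtual void onFrame(const FakeFrame& frame) = 0;
};

// Plays the role of IZoomSDKRenderer, with one subscription at a time (assumption).
class FakeRenderer {
public:
    explicit FakeRenderer(FakeDelegate* delegate) : m_delegate(delegate) {}

    void subscribe(std::uint32_t userId, FakeDataType type) {
        m_userId = userId;
        m_type = type;
        m_subscribed = true;
    }

    void unSubscribe() { m_subscribed = false; }

    // Simulates frame delivery: only matching frames reach the delegate.
    void deliver(const FakeFrame& frame) {
        if (m_subscribed && frame.userId == m_userId && frame.type == m_type) {
            m_delegate->onFrame(frame);
        }
    }

private:
    FakeDelegate* m_delegate;
    std::uint32_t m_userId = 0;
    FakeDataType m_type = FakeDataType::Video;
    bool m_subscribed = false;
};

// Counts the frames it receives.
class CountingDelegate : public FakeDelegate {
public:
    void onFrame(const FakeFrame&) override { ++frames; }
    int frames = 0;
};
```

A fake like this is also handy for exercising frame-handling logic without joining a meeting.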

## Required Headers

```cpp
#include <meeting_service_interface.h>
#include <meeting_service_components/meeting_sharing_interface.h>
#include <meeting_service_components/meeting_recording_interface.h>
#include <rawdata/zoom_rawdata_api.h>
#include <rawdata/rawdata_renderer_interface.h>
#include <zoom_sdk_raw_data_def.h>  // Full definition of YUVRawDataI420
```

## Step 1: Implement the Renderer Delegate

```cpp
// ZoomSDKShareRendererDelegate.h
#pragma once
#include <rawdata/rawdata_renderer_interface.h>
#include <fstream>
#include <string>

class ZoomSDKShareRendererDelegate : public ZOOMSDK::IZoomSDKRendererDelegate {
public:
    ZoomSDKShareRendererDelegate();
    virtual ~ZoomSDKShareRendererDelegate();

    // Called when a share frame is received
    virtual void onRawDataFrameReceived(ZOOMSDK::YUVRawDataI420* data) override;

    // Called when renderer status changes
    virtual void onRawDataStatusChanged(
        ZOOMSDK::RawDataStatus status
    ) override;

    // Called when resolution changes
    virtual void onRendererBeDestroyed() override;

    // Frame statistics
    unsigned int getFrameCount() const { return m_frameCount; }
    void resetFrameCount() { m_frameCount = 0; }

    // Enable/disable file output
    void enableFileOutput(const std::string& filename);
    void disableFileOutput();

private:
    unsigned int m_frameCount;
    std::ofstream m_outputFile;
    bool m_writeToFile;
    int m_lastWidth;
    int m_lastHeight;
};
```

```cpp
// ZoomSDKShareRendererDelegate.cpp
#include "ZoomSDKShareRendererDelegate.h"
#include <zoom_sdk_raw_data_def.h>  // Needed to call YUVRawDataI420 methods
#include <iostream>

using namespace ZOOMSDK;

ZoomSDKShareRendererDelegate::ZoomSDKShareRendererDelegate()
    : m_frameCount(0)
    , m_writeToFile(false)
    , m_lastWidth(0)
    , m_lastHeight(0) {}

ZoomSDKShareRendererDelegate::~ZoomSDKShareRendererDelegate() {
    disableFileOutput();
}

void ZoomSDKShareRendererDelegate::onRawDataFrameReceived(YUVRawDataI420* data) {
    if (!data) return;

    m_frameCount++;

    // Get frame dimensions
    unsigned int width = data->GetStreamWidth();
    unsigned int height = data->GetStreamHeight();

    // Check for resolution change
    if (width != m_lastWidth || height != m_lastHeight) {
        std::cout << "[Share] Resolution changed: " 
                  << width << "x" << height << std::endl;
        m_lastWidth = width;
        m_lastHeight = height;
    }

    // Log every 30th frame
    if (m_frameCount % 30 == 0) {
        std::cout << "[Share] Frame " << m_frameCount 
                  << " - " << width << "x" << height 
                  << std::endl;
    }

    // YUV420 data access
    char* yBuffer = data->GetYBuffer();
    char* uBuffer = data->GetUBuffer();
    char* vBuffer = data->GetVBuffer();

    // Calculate plane sizes for YUV420 (assumes even width and height)
    unsigned int ySize = width * height;
    unsigned int uvSize = (width / 2) * (height / 2);

    // Write to file if enabled
    if (m_writeToFile && m_outputFile.is_open()) {
        m_outputFile.write(yBuffer, ySize);
        m_outputFile.write(uBuffer, uvSize);
        m_outputFile.write(vBuffer, uvSize);
    }

    // Process the frame (e.g., display, encode, analyze)
    // The data is in YUV I420 format:
    // - Y plane: width * height bytes (luminance)
    // - U plane: (width/2) * (height/2) bytes (chrominance)
    // - V plane: (width/2) * (height/2) bytes (chrominance)
}

void ZoomSDKShareRendererDelegate::onRawDataStatusChanged(RawDataStatus status) {
    switch (status) {
        case RawData_On:
            std::cout << "[Share] Raw data: ON" << std::endl;
            break;
        case RawData_Off:
            std::cout << "[Share] Raw data: OFF" << std::endl;
            break;
        default:
            std::cout << "[Share] Raw data status: " << status << std::endl;
    }
}

void ZoomSDKShareRendererDelegate::onRendererBeDestroyed() {
    std::cout << "[Share] Renderer being destroyed" << std::endl;
    disableFileOutput();
}

void ZoomSDKShareRendererDelegate::enableFileOutput(const std::string& filename) {
    disableFileOutput();
    m_outputFile.open(filename, std::ios::binary);
    if (m_outputFile.is_open()) {
        m_writeToFile = true;
        std::cout << "[Share] Writing to: " << filename << std::endl;
    } else {
        std::cerr << "[Share] Failed to open: " << filename << std::endl;
    }
}

void ZoomSDKShareRendererDelegate::disableFileOutput() {
    if (m_outputFile.is_open()) {
        m_outputFile.close();
    }
    m_writeToFile = false;
}
```
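
Slow work such as encoding or analysis is usually better done outside the callback. The sketch below copies the three planes into owned memory and hands them to a worker through a bounded queue. It assumes that planes are tightly packed and that width and height are even. `OwnedFrame`, `copyI420`, and `FrameQueue` are hypothetical helpers.

```cpp
#include <cstddef>
#include <deque>
#include <mutex>
#include <utility>
#include <vector>

// Hypothetical owned copy of a frame: Y, then U, then V in one buffer.
struct OwnedFrame {
    unsigned int width = 0;
    unsigned int height = 0;
    std::vector<char> data;
};

// Assumes tightly packed planes and even dimensions.
OwnedFrame copyI420(unsigned int width, unsigned int height,
                    const char* y, const char* u, const char* v) {
    const std::size_t ySize = static_cast<std::size_t>(width) * height;
    const std::size_t uvSize = static_cast<std::size_t>(width / 2) * (height / 2);

    OwnedFrame frame;
    frame.width = width;
    frame.height = height;
    frame.data.reserve(ySize + 2 * uvSize);
    frame.data.insert(frame.data.end(), y, y + ySize);
    frame.data.insert(frame.data.end(), u, u + uvSize);
    frame.data.insert(frame.data.end(), v, v + uvSize);
    return frame;
}

// Hypothetical thread-safe queue that drops the oldest frame when full.
class FrameQueue {
public:
    explicit FrameQueue(std::size_t capacity)
        : m_capacity(capacity > 0 ? capacity : 1) {}

    void push(OwnedFrame frame) {
        std::lock_guard<std::mutex> lock(m_mutex);
        if (m_frames.size() >= m_capacity) {
            m_frames.pop_front();
            ++m_dropped;
        }
        m_frames.push_back(std::move(frame));
    }

    // Returns false when no frame is waiting.
    bool tryPop(OwnedFrame& out) {
        std::lock_guard<std::mutex> lock(m_mutex);
        if (m_frames.empty()) return false;
        out = std::move(m_frames.front());
        m_frames.pop_front();
        return true;
    }

    std::size_t dropped() const {
        std::lock_guard<std::mutex> lock(m_mutex);
        return m_dropped;
    }

private:
    std::size_t m_capacity;
    std::size_t m_dropped = 0;
    std::deque<OwnedFrame> m_frames;
    mutable std::mutex m_mutex;
};
```

Inside `onRawDataFrameReceived`, a call such as `queue.push(copyI420(width, height, yBuffer, uBuffer, vBuffer))` keeps the callback short. Dropping the oldest frame bounds memory use when the worker falls behind.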

## Step 2: Initialize Share Capture

```cpp
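// Also include the SDK headers listed under "Required Headers"
#include <iostream>
#include "ZoomSDKShareRendererDelegate.h"

using namespace ZOOMSDK;

// Global variables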
ZoomSDKShareRendererDelegate* g_shareDelegate = nullptr;
IZoomSDKRenderer* g_shareRenderer = nullptr;
IMeetingShareController* g_shareController = nullptr;
IMeetingRecordingController* g_recordController = nullptr;

void initializeShareCapture(IMeetingService* meetingService) {
    // Get controllers
    g_shareController = meetingService->GetMeetingShareController();
    g_recordController = meetingService->GetMeetingRecordingController();
    
    if (!g_shareController || !g_recordController) {
        std::cerr << "Failed to get controllers" << std::endl;
        return;
    }
    
    // Create delegate
    g_shareDelegate = new ZoomSDKShareRendererDelegate();
    
    std::cout << "Share capture initialized" << std::endl;
}
```

## Step 3: Find Sharing User and Subscribe

```cpp
unsigned int getSharingUserId() {
    if (!g_shareController) return 0;
    
    // Get list of users currently sharing
    IList<unsigned int>* sharingUsers = g_shareController->GetViewableSharingUserList();
    
    if (!sharingUsers || sharingUsers->GetCount() == 0) {
        std::cout << "No one is sharing" << std::endl;
        return 0;
    }
    
    // Take the first sharing user; the list may contain more than one
    unsigned int userId = sharingUsers->GetItem(0);
    std::cout << "User " << userId << " is sharing" << std::endl;
    
    return userId;
}

void startShareCapture() {
    if (!g_shareDelegate) return;
    
    // Start raw recording first (required for raw data access)
    SDKError err = g_recordController->StartRawRecording();
    if (err != SDKERR_SUCCESS) {
        std::cerr << "Failed to start raw recording: " << err << std::endl;
        return;
    }
    
    // Create renderer
    err = createRenderer(&g_shareRenderer, g_shareDelegate);
    if (err != SDKERR_SUCCESS) {
        std::cerr << "Failed to create renderer: " << err << std::endl;
        return;
    }
    
    // Get sharing user
    unsigned int userId = getSharingUserId();
    if (userId == 0) {
        std::cout << "No sharing user to subscribe to" << std::endl;
        return;
    }
    
    // Subscribe to share raw data
    err = g_shareRenderer->subscribe(userId, RAW_DATA_TYPE_SHARE);
    if (err == SDKERR_SUCCESS) {
        std::cout << "Subscribed to share from user " << userId << std::endl;
        
        // Optionally save to file
        g_shareDelegate->enableFileOutput("share_capture.yuv");
    } else {
        std::cerr << "Failed to subscribe: " << err << std::endl;
    }
}

void stopShareCapture() {
    if (g_shareRenderer) {
        g_shareRenderer->unSubscribe();
        std::cout << "Unsubscribed from share" << std::endl;
    }
    
    if (g_shareDelegate) {
        g_shareDelegate->disableFileOutput();
    }
}
```
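
`getSharingUserId()` only looks at the first entry of the list. To follow several sharers, one approach is to compare the users you are subscribed to with the users currently sharing. This is a minimal sketch, assuming one renderer is kept per subscribed user; `ShareDiff` and `diffSharers` are hypothetical helpers.

```cpp
#include <algorithm>
#include <iterator>
#include <set>
#include <vector>

// Hypothetical result type: which subscriptions to add and which to drop.
struct ShareDiff {
    std::vector<unsigned int> toSubscribe;
    std::vector<unsigned int> toUnsubscribe;
};

// Hypothetical helper; std::set keeps both inputs sorted for set_difference.
ShareDiff diffSharers(const std::set<unsigned int>& subscribed,
                      const std::set<unsigned int>& sharingNow) {
    ShareDiff diff;

    // Sharing now but not yet subscribed
    std::set_difference(sharingNow.begin(), sharingNow.end(),
                        subscribed.begin(), subscribed.end(),
                        std::back_inserter(diff.toSubscribe));

    // Subscribed but no longer sharing
    std::set_difference(subscribed.begin(), subscribed.end(),
                        sharingNow.begin(), sharingNow.end(),
                        std::back_inserter(diff.toUnsubscribe));
    return diff;
}
```

Fill `sharingNow` by looping over `GetViewableSharingUserList()` with `GetCount()` and `GetItem()`, then apply the result to your renderers.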

## Step 4: Handle Share Events

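To be notified when sharing starts or stops, implement `IMeetingShareCtrlEvent`. The callbacks and their signatures must match the ones declared in `meeting_sharing_interface.h` for your SDK version: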

```cpp
// MeetingShareCtrlEventListener.h
#pragma once
#include <functional>
#include <meeting_service_components/meeting_sharing_interface.h>

class MeetingShareCtrlEventListener : public ZOOMSDK::IMeetingShareCtrlEvent {
public:
    using ShareStartedCallback = std::function<void(unsigned int)>;
    using ShareStoppedCallback = std::function<void()>;
    
    MeetingShareCtrlEventListener(
        ShareStartedCallback onStarted = nullptr,
        ShareStoppedCallback onStopped = nullptr
    );

    // Sharing status changed
    virtual void onSharingStatus(
        ZOOMSDK::SharingStatus status,
        unsigned int userId
    ) override;

    // Someone started sharing
    virtual void onLockShareStatus(bool bLocked) override;
    
    // Share content changed
    virtual void onShareContentNotification(
        ZOOMSDK::ShareInfo* shareInfo
    ) override;

    // Switching from multi-share to single-share needs confirmation
    virtual void onMultiShareSwitchToSingleShareNeedConfirm(
        ZOOMSDK::IShareSwitchMultiToSingleConfirmHandler* handler
    ) override;

    virtual void onShareSettingTypeChangedNotification(
        ZOOMSDK::ShareSettingType type
    ) override;

    virtual void onSharedVideoEnded() override;

private:
    ShareStartedCallback m_onStarted;
    ShareStoppedCallback m_onStopped;
};
```

```cpp
// MeetingShareCtrlEventListener.cpp
#include "MeetingShareCtrlEventListener.h"
#include <iostream>

using namespace ZOOMSDK;

MeetingShareCtrlEventListener::MeetingShareCtrlEventListener(
    ShareStartedCallback onStarted,
    ShareStoppedCallback onStopped
) : m_onStarted(onStarted), m_onStopped(onStopped) {}

void MeetingShareCtrlEventListener::onSharingStatus(
    SharingStatus status,
    unsigned int userId
) {
    switch (status) {
        case Sharing_Self_Send_Begin:
            std::cout << "Started sharing (self)" << std::endl;
            break;
        case Sharing_Self_Send_End:
            std::cout << "Stopped sharing (self)" << std::endl;
            break;
        case Sharing_Other_Share_Begin:
            std::cout << "User " << userId << " started sharing" << std::endl;
            if (m_onStarted) m_onStarted(userId);
            break;
        case Sharing_Other_Share_End:
            std::cout << "User " << userId << " stopped sharing" << std::endl;
            if (m_onStopped) m_onStopped();
            break;
        case Sharing_View_Other_Sharing:
            std::cout << "Viewing share from user " << userId << std::endl;
            break;
        case Sharing_Pause:
            std::cout << "Sharing paused" << std::endl;
            break;
        case Sharing_Resume:
            std::cout << "Sharing resumed" << std::endl;
            break;
        default:
            std::cout << "Sharing status: " << status << std::endl;
    }
}

void MeetingShareCtrlEventListener::onLockShareStatus(bool bLocked) {
    std::cout << "Share lock: " << (bLocked ? "LOCKED" : "UNLOCKED") << std::endl;
}

void MeetingShareCtrlEventListener::onShareContentNotification(ShareInfo* shareInfo) {
    if (shareInfo) {
        std::cout << "Share content changed" << std::endl;
    }
}

void MeetingShareCtrlEventListener::onMultiShareSwitchToSingleShareNeedConfirm(
    IShareSwitchMultiToSingleConfirmHandler* handler
) {
    // Handle multi-share to single-share switch
}

void MeetingShareCtrlEventListener::onShareSettingTypeChangedNotification(
    ShareSettingType type
) {
    std::cout << "Share setting changed" << std::endl;
}

void MeetingShareCtrlEventListener::onSharedVideoEnded() {
    std::cout << "Shared video ended" << std::endl;
}
```
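
The listener above calls `m_onStopped` for any user's `Sharing_Other_Share_End`, even if a different user is being captured. A small tracker can filter those events. This sketch assumes a single capture at a time and treats user ID `0` as "nobody", as `getSharingUserId()` does; `ShareTracker` and `CaptureAction` are hypothetical names.

```cpp
// Hypothetical actions the caller should take in response to an event.
enum class CaptureAction { None, Start, Stop };

// Hypothetical tracker for the one user currently being captured.
class ShareTracker {
public:
    // Call on Sharing_Other_Share_Begin.
    CaptureAction onOtherShareBegin(unsigned int userId) {
        if (userId == 0 || m_activeUser != 0) return CaptureAction::None;
        m_activeUser = userId;
        return CaptureAction::Start;
    }

    // Call on Sharing_Other_Share_End; ignores users that are not being captured.
    CaptureAction onOtherShareEnd(unsigned int userId) {
        if (m_activeUser == 0 || userId != m_activeUser) return CaptureAction::None;
        m_activeUser = 0;
        return CaptureAction::Stop;
    }

    unsigned int activeUser() const { return m_activeUser; }

private:
    unsigned int m_activeUser = 0;  // 0 means no capture in progress (assumption)
};
```

The tracker can live inside the listener, where `onSharingStatus` already has the `userId`, so the callbacks fire only for `Start` and `Stop`.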

## Complete Integration Example

```cpp
#include "MeetingShareCtrlEventListener.h"

// Global share event listener
MeetingShareCtrlEventListener* g_shareEventListener = nullptr;

void onInMeeting(IMeetingService* meetingService) {
    // Initialize share capture
    initializeShareCapture(meetingService);
    if (!g_shareDelegate) return;  // Initialization failed; controllers may be null
    
    // Set up share event listener
    g_shareEventListener = new MeetingShareCtrlEventListener(
        // On share started
        [](unsigned int userId) {
            std::cout << "Starting capture for user " << userId << std::endl;
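            // Subscribes to the first sharing user, which may differ from
            // userId when several participants are sharing
            startShareCapture();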
        },
        // On share stopped
        []() {
            std::cout << "Stopping capture" << std::endl;
            stopShareCapture();
        }
    );
    
    g_shareController->SetEvent(g_shareEventListener);
    
    // Check if someone is already sharing
    unsigned int sharingUser = getSharingUserId();
    if (sharingUser != 0) {
        startShareCapture();
    }
}

// Cleanup
void cleanup() {
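    stopShareCapture();
    
    // Balance the earlier StartRawRecording() call
    if (g_recordController) {
        g_recordController->StopRawRecording();
    }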
    
    if (g_shareRenderer) {
        // Renderer will be destroyed when unsubscribed
        g_shareRenderer = nullptr;
    }
    
    delete g_shareDelegate;
    g_shareDelegate = nullptr;
    
    delete g_shareEventListener;
    g_shareEventListener = nullptr;
}
```
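
Teardown order matters here: the delegate has to outlive the renderer that calls into it. One way to keep the order right is to register each undo step as soon as its setup step succeeds and run the steps in reverse. This is a minimal sketch; `CleanupStack` is a hypothetical helper, and it assumes the registered steps do not throw.

```cpp
#include <functional>
#include <utility>
#include <vector>

// Hypothetical helper that runs registered steps in last-in, first-out order.
class CleanupStack {
public:
    CleanupStack() = default;
    CleanupStack(const CleanupStack&) = delete;
    CleanupStack& operator=(const CleanupStack&) = delete;

    // Assumes steps do not throw, since this runs in a destructor.
    ~CleanupStack() { run(); }

    void defer(std::function<void()> step) {
        m_steps.push_back(std::move(step));
    }

    // Each step is removed before it runs, so calling run() twice is safe.
    void run() {
        while (!m_steps.empty()) {
            std::function<void()> step = std::move(m_steps.back());
            m_steps.pop_back();
            step();
        }
    }

private:
    std::vector<std::function<void()>> m_steps;
};
```

Registering "delete delegate", then "unsubscribe" makes them run as unsubscribe, delete.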

## Sharing Status Values

```cpp
enum SharingStatus {
    Sharing_Self_Send_Begin,     // You started sharing
    Sharing_Self_Send_End,       // You stopped sharing
    Sharing_Other_Share_Begin,   // Someone else started sharing
    Sharing_Other_Share_End,     // Someone else stopped sharing
    Sharing_View_Other_Sharing,  // Viewing someone's share
    Sharing_Pause,               // Sharing paused
    Sharing_Resume,              // Sharing resumed
    Sharing_ContentTypeChange,   // Content type changed
    Sharing_SelfStartAudioShare, // Started audio share
    Sharing_SelfStopAudioShare   // Stopped audio share
};
```

## Raw Data Types

```cpp
enum RawDataType {
    RAW_DATA_TYPE_VIDEO = 0,  // Video frames
    RAW_DATA_TYPE_SHARE       // Screen share frames
};
```

## Permission Requirements

To receive screen share raw data, you need:

1. **Recording permission**: Be the host or a co-host, or have recording permission granted to you
2. **Active raw recording**: Call `StartRawRecording()` before subscribing

```cpp
bool checkPermission() {
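    if (!g_recordController) return false;

    // First argument false: check local recording rather than cloud recording
    SDKError err = g_recordController->CanStartRecording(false, 0);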
    if (err != SDKERR_SUCCESS) {
        std::cout << "Requesting recording permission..." << std::endl;
        g_recordController->RequestLocalRecordingPrivilege();
        return false;
    }
    return true;
}
```
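
`checkPermission()` returns `false` right after sending the request, so capture has to be retried once an answer arrives. The sketch below remembers that a start is pending. It assumes the grant or denial is reported later through a recording event callback that you forward to `onPrivilegeChanged`; `CaptureGate` and its members are hypothetical.

```cpp
#include <functional>
#include <utility>

// Hypothetical helper that defers capture until recording permission is granted.
class CaptureGate {
public:
    CaptureGate(std::function<bool()> canRecord,
                std::function<void()> requestPrivilege,
                std::function<void()> startCapture)
        : m_canRecord(std::move(canRecord))
        , m_request(std::move(requestPrivilege))
        , m_start(std::move(startCapture)) {}

    // Starts immediately if allowed; otherwise sends at most one pending request.
    void tryStart() {
        if (m_canRecord()) {
            m_pending = false;
            m_start();
            return;
        }
        if (!m_pending) {
            m_pending = true;
            m_request();
        }
    }

    // Assumed to be called from your recording event listener.
    void onPrivilegeChanged(bool granted) {
        if (!m_pending) return;
        m_pending = false;
        if (granted) m_start();
    }

private:
    std::function<bool()> m_canRecord;
    std::function<void()> m_request;
    std::function<void()> m_start;
    bool m_pending = false;
};
```

Wire the three callbacks to `CanStartRecording()`, `RequestLocalRecordingPrivilege()`, and `startShareCapture()`. The pending flag avoids sending a new request on every share event.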

## Converting YUV to RGB/Image

The raw data is in YUV420 (I420) format. To convert a frame to BGR (OpenCV's channel order) and save it as an image:

```cpp
// Using OpenCV
#include <cstring>
#include <string>
#include <opencv2/opencv.hpp>

void saveFrameAsImage(YUVRawDataI420* data, const std::string& filename) {
    int width = data->GetStreamWidth();
    int height = data->GetStreamHeight();
    
    // Allocate a single-channel Mat large enough for all three planes
    // (assumes even width and height)
    cv::Mat yuvFrame(height + height/2, width, CV_8UC1);
    
    // Copy Y plane
    memcpy(yuvFrame.data, data->GetYBuffer(), width * height);
    
    // Copy U and V planes (interleaved in I420)
    memcpy(yuvFrame.data + width * height, 
           data->GetUBuffer(), (width/2) * (height/2));
    memcpy(yuvFrame.data + width * height + (width/2) * (height/2), 
           data->GetVBuffer(), (width/2) * (height/2));
    
    // Convert to BGR
    cv::Mat bgrFrame;
    cv::cvtColor(yuvFrame, bgrFrame, cv::COLOR_YUV2BGR_I420);
    
    // Save
    cv::imwrite(filename, bgrFrame);
}
```
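
Without OpenCV, the conversion can be written directly, which also shows how each U/V sample covers a 2x2 block of Y samples. This is a minimal sketch, assuming BT.601 limited-range color, tightly packed planes, and even dimensions; `i420ToRgb` and `clampScaled` are hypothetical helpers.

```cpp
#include <cstddef>
#include <cstdint>
#include <vector>

// Converts a value scaled by 256 back to a byte, clamped to [0, 255].
static std::uint8_t clampScaled(int value) {
    if (value < 0) return 0;
    value >>= 8;
    return static_cast<std::uint8_t>(value > 255 ? 255 : value);
}

// Hypothetical helper: returns packed RGB, 3 bytes per pixel.
// Assumes BT.601 limited range (Y in 16..235) and even width and height.
std::vector<std::uint8_t> i420ToRgb(unsigned int width, unsigned int height,
                                    const char* yPlane, const char* uPlane,
                                    const char* vPlane) {
    std::vector<std::uint8_t> rgb(static_cast<std::size_t>(width) * height * 3);
    const std::size_t chromaWidth = width / 2;

    for (std::size_t row = 0; row < height; ++row) {
        for (std::size_t col = 0; col < width; ++col) {
            const std::size_t yIndex = row * width + col;
            // One chroma sample is shared by each 2x2 block of pixels
            const std::size_t uvIndex = (row / 2) * chromaWidth + (col / 2);

            // Read samples as unsigned bytes, then remove the range offsets
            const int c = static_cast<unsigned char>(yPlane[yIndex]) - 16;
            const int d = static_cast<unsigned char>(uPlane[uvIndex]) - 128;
            const int e = static_cast<unsigned char>(vPlane[uvIndex]) - 128;

            std::uint8_t* pixel = &rgb[yIndex * 3];
            pixel[0] = clampScaled(298 * c + 409 * e + 128);            // R
            pixel[1] = clampScaled(298 * c - 100 * d - 208 * e + 128);  // G
            pixel[2] = clampScaled(298 * c + 516 * d + 128);            // B
        }
    }
    return rgb;
}
```

The cast to `unsigned char` matters because the buffers are `char*`, and samples above 127 would otherwise be read as negative where `char` is signed.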

## Common Pitfalls

1. **No share data**: Make sure someone is actually sharing before subscribing
2. **Raw recording**: Call `StartRawRecording()` before subscribing to the share
3. **Permission**: Recording permission is required for raw data access
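4. **Multiple sharers**: `GetViewableSharingUserList()` returns all sharing users; `getSharingUserId()` picks only the first
5. **Resolution changes**: Share resolution can change mid-stream (for example, when the shared window is resized), so read the width and height from every frame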
6. **Frame rate**: Screen share frame rate is typically lower than video (varies by content)
7. **Subscribe timing**: Subscribe after sharing starts, not before
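
Resolution changes are a problem for raw `.yuv` output in particular: the file has no header, so frames of different sizes in one file cannot be played back with a single frame size. One option is to start a new file whenever the size changes. This is a minimal sketch; `SegmentNamer` and its file naming scheme are hypothetical.

```cpp
#include <string>
#include <utility>

// Hypothetical helper that picks a new file name for each run of same-size frames.
class SegmentNamer {
public:
    explicit SegmentNamer(std::string prefix) : m_prefix(std::move(prefix)) {}

    // Returns true and sets filename on the first frame and on every size change.
    bool needsNewFile(unsigned int width, unsigned int height, std::string& filename) {
        if (m_index > 0 && width == m_width && height == m_height) return false;

        m_width = width;
        m_height = height;
        // Assumed naming scheme: <prefix>_<index>_<width>x<height>.yuv
        filename = m_prefix + "_" + std::to_string(m_index) + "_" +
                   std::to_string(width) + "x" + std::to_string(height) + ".yuv";
        ++m_index;
        return true;
    }

private:
    std::string m_prefix;
    unsigned int m_width = 0;
    unsigned int m_height = 0;
    unsigned int m_index = 0;
};
```

When `needsNewFile` returns `true`, pass the name to `enableFileOutput()`, which closes the previous file before opening the new one. Keeping the size in the name makes playback straightforward, for example `ffplay -f rawvideo -pixel_format yuv420p -video_size 1920x1080 share_0_1920x1080.yuv`.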

## Difference from Video Capture

| Aspect | Video Capture | Share Capture |
|--------|---------------|---------------|
| Data Type | `RAW_DATA_TYPE_VIDEO` | `RAW_DATA_TYPE_SHARE` |
| Source | Webcam | Screen/Window/App |
| Resolution | Fixed camera resolution | Dynamic (window size) |
| Frame Rate | Consistent (30fps) | Variable (content-dependent) |
| User List | Participants controller | Share controller |

Both use the same `IZoomSDKRenderer` and `IZoomSDKRendererDelegate` interfaces.
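
Because the share frame rate varies, a frame count alone does not tell you elapsed time. The sketch below measures the rate over a sliding one-second window, assuming you record your own arrival time for each frame with a monotonic clock. `FrameRateMeter` and `steadyNowMs` are hypothetical helpers.

```cpp
#include <chrono>
#include <cstddef>
#include <cstdint>
#include <deque>

// Hypothetical helper: monotonic time in milliseconds.
std::int64_t steadyNowMs() {
    using namespace std::chrono;
    return duration_cast<milliseconds>(steady_clock::now().time_since_epoch()).count();
}

// Hypothetical meter counting frames that arrived in the last 1000 ms.
class FrameRateMeter {
public:
    void addFrame(std::int64_t nowMs) {
        m_arrivals.push_back(nowMs);
        prune(nowMs);
    }

    std::size_t framesInLastSecond(std::int64_t nowMs) {
        prune(nowMs);
        return m_arrivals.size();
    }

private:
    // Drops arrivals that are 1000 ms old or older.
    void prune(std::int64_t nowMs) {
        while (!m_arrivals.empty() && m_arrivals.front() <= nowMs - 1000) {
            m_arrivals.pop_front();
        }
    }

    std::deque<std::int64_t> m_arrivals;
};
```

Call `meter.addFrame(steadyNowMs())` from `onRawDataFrameReceived`. Add a mutex if the value is read from another thread.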
