# Video Advanced Features: Level 3 Helpers

## Overview

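`IMeetingVideoController` exposes three Level 3 helpers for advanced video operations. "Level 3" refers to depth in the navigation path: `IMeetingService` (Level 1) returns the video controller (Level 2), which in turn returns these helpers: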

| Helper | Getter | Platform | Purpose |
|--------|--------|----------|---------|
| `IMeetingCameraHelper` | `GetMeetingCameraHelper(userid)` | Cross-platform | Remote PTZ camera control |
| `ISetVideoOrderHelper` | `GetSetVideoOrderHelper()` | Windows-only | Batch-set the video order in gallery view |
| `ICameraController` | `GetMyCameraController()` | Windows-only | Control the local camera device |

---

## Navigation Path

```
IMeetingService
  └─► GetMeetingVideoController()
        ├─► GetMeetingCameraHelper(userid)    // Remote camera PTZ control
        ├─► GetSetVideoOrderHelper()          // Gallery video order (Windows)
        └─► GetMyCameraController()           // Local camera device (Windows)
```

---

## 1. Remote Camera Control (IMeetingCameraHelper)

Control the PTZ (pan-tilt-zoom) camera of a remote participant who has granted you permission.

### Get the Helper

```cpp
// Get the video controller first
IMeetingVideoController* videoCtrl = meetingService->GetMeetingVideoController();
if (!videoCtrl) return;

// Get the camera helper for a specific user (12345 is a placeholder ID)
unsigned int targetUserId = 12345;
IMeetingCameraHelper* cameraHelper = videoCtrl->GetMeetingCameraHelper(targetUserId);
if (!cameraHelper) {
    // The user doesn't exist or doesn't have a controllable camera
    return;
}
```

### Check Controllability

```cpp
// Check whether we can already control this user's camera
if (!cameraHelper->CanControlCamera()) {
    // Not yet: request control first
    SDKError err = cameraHelper->RequestControlRemoteCamera();
    if (err != SDKERR_SUCCESS) {
        // Request failed (the user may not have a PTZ camera)
        return;
    }
    // Request sent: wait for onCameraControlRequestResult before moving the camera
    return;
}
```
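The check above has three possible outcomes: control is already held, a request is pending, or the request failed. The following is a minimal sketch that makes those outcomes explicit for the caller. `ControlStatus`, `EnsureCameraControl`, and `SDKERR_EXAMPLE_FAILURE` are hypothetical names, not SDK API, and the `SDKError` enum is only a stand-in so the sketch compiles without the SDK headers.

```cpp
// Stand-in for the SDK enum (assumption). Remove when building against the SDK.
enum SDKError { SDKERR_SUCCESS = 0, SDKERR_EXAMPLE_FAILURE };

// Hypothetical result type, not part of the SDK.
enum class ControlStatus {
    Ready,    // Movement calls can be issued now
    Pending,  // Request sent; wait for onCameraControlRequestResult
    Failed    // No helper, or the request could not be sent
};

// Hypothetical helper. CameraHelper would be IMeetingCameraHelper in real code.
template <typename CameraHelper>
ControlStatus EnsureCameraControl(CameraHelper* helper) {
    if (!helper) {
        return ControlStatus::Failed;
    }
    if (helper->CanControlCamera()) {
        return ControlStatus::Ready;  // No request needed
    }
    // A successful return means the request was sent, not that it was approved
    return helper->RequestControlRemoteCamera() == SDKERR_SUCCESS
               ? ControlStatus::Pending
               : ControlStatus::Failed;
}
```

A UI could enable its PTZ buttons on `Ready`, show a waiting indicator on `Pending`, and report an error on `Failed`.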

### Camera Movement Operations

```cpp
// All movement methods accept a range value from 10 to 100 (default: 50)
// Higher values produce a faster or larger movement

// Pan left/right
cameraHelper->TurnLeft(50);   // Pan left
cameraHelper->TurnRight(50);  // Pan right

// Tilt up/down
cameraHelper->TurnUp(50);     // Tilt up
cameraHelper->TurnDown(50);   // Tilt down

// Zoom in/out
cameraHelper->ZoomIn(50);     // Zoom in
cameraHelper->ZoomOut(50);    // Zoom out
```
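Because the movement methods accept values from 10 to 100, input from a slider or joystick needs to be mapped into that range. Here is a minimal sketch for the pan axis, assuming a signed input where negative means left and positive means right. `ClampCameraRange` and `Pan` are hypothetical helpers, not SDK API.

```cpp
// Range limits for the movement methods
constexpr unsigned int kMinCameraRange = 10;
constexpr unsigned int kMaxCameraRange = 100;

// Hypothetical helper: force a value into [10, 100]
unsigned int ClampCameraRange(unsigned int requested) {
    if (requested < kMinCameraRange) return kMinCameraRange;
    if (requested > kMaxCameraRange) return kMaxCameraRange;
    return requested;
}

// Hypothetical helper. CameraHelper would be IMeetingCameraHelper in real code.
// Assumed sign convention: amount < 0 pans left, amount > 0 pans right.
template <typename CameraHelper>
void Pan(CameraHelper& helper, int amount) {
    if (amount == 0) return;  // Neutral input: do not move

    // Take the absolute value in unsigned arithmetic so INT_MIN cannot overflow
    const unsigned int raw = static_cast<unsigned int>(amount);
    const unsigned int magnitude = amount < 0 ? 0u - raw : raw;
    const unsigned int range = ClampCameraRange(magnitude);

    if (amount < 0) {
        helper.TurnLeft(range);
    } else {
        helper.TurnRight(range);
    }
}
```

For example, `Pan(*cameraHelper, -5)` calls `TurnLeft(10)` and `Pan(*cameraHelper, 250)` calls `TurnRight(100)`. The same shape works for tilt and zoom.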

### Release Control

```cpp
// Release the camera when you no longer need to control it
cameraHelper->GiveUpControlRemoteCamera();
```
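An early return can easily skip the release call. One way to avoid that is an RAII guard, sketched here. `CameraControlGuard` is a hypothetical class, not SDK API.

```cpp
// Hypothetical RAII guard. CameraHelper would be IMeetingCameraHelper in real code.
// The guard never deletes the pointer.
template <typename CameraHelper>
class CameraControlGuard {
public:
    explicit CameraControlGuard(CameraHelper* helper) : m_helper(helper) {}
    ~CameraControlGuard() { Release(); }

    // Non-copyable, so control is given up at most once
    CameraControlGuard(const CameraControlGuard&) = delete;
    CameraControlGuard& operator=(const CameraControlGuard&) = delete;

    // Give up control now; later calls do nothing
    void Release() {
        if (m_helper) {
            m_helper->GiveUpControlRemoteCamera();
            m_helper = nullptr;
        }
    }

    // Forget the helper without calling the SDK (e.g. after control was revoked)
    void Dismiss() { m_helper = nullptr; }

private:
    CameraHelper* m_helper;
};
```

Construct the guard once control has been granted, for example `CameraControlGuard<IMeetingCameraHelper> guard(cameraHelper);`, and keep it alive for as long as the camera is in use.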

### Handle Camera Control Requests (Callback)

```cpp
class MyCameraEventHandler : public IMeetingVideoCtrlEvent {
public:
    void onCameraControlRequestReceived(
        unsigned int userId,
        CameraControlRequestType requestType,
        ICameraControlRequestHandler* pHandler) override
    {
        if (requestType == CameraControlRequestType_RequestControl) {
            // Another participant wants to control our camera: approve or decline
            if (pHandler) {
                pHandler->Approve();  // or pHandler->Decline();
            }
        } else if (requestType == CameraControlRequestType_GiveUpControl) {
            // The participant released control of our camera
        }
    }
    
    void onCameraControlRequestResult(
        unsigned int userId,
        CameraControlRequestResult result) override
    {
        switch (result) {
            case CameraControlRequestResult_Approve:
                // Our request was approved, so we can now control the camera
                break;
            case CameraControlRequestResult_Decline:
                // Our request was declined
                break;
            case CameraControlRequestResult_Revoke:
                // Our control was revoked
                break;
        }
    }
    
    // ... other callback implementations
};
```
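The result callback drives a small state machine: a request moves a user to pending, an approval grants control, and a decline or revoke resets it. The sketch below tracks that state per user, assuming the callback's `userId` identifies the camera owner. `CameraControlTracker` and its methods are hypothetical, and the enum is a stand-in for the SDK definition.

```cpp
#include <unordered_map>

// Stand-in for the SDK enum (assumption). Remove when building against the SDK.
enum CameraControlRequestResult {
    CameraControlRequestResult_Approve,
    CameraControlRequestResult_Decline,
    CameraControlRequestResult_Revoke
};

// Hypothetical tracker, not part of the SDK
class CameraControlTracker {
public:
    enum class State { Idle, Pending, Granted };

    // Call after RequestControlRemoteCamera() returns SDKERR_SUCCESS
    void OnRequestSent(unsigned int userId) { m_states[userId] = State::Pending; }

    // Call from onCameraControlRequestResult (userId assumed to be the camera owner)
    void OnResult(unsigned int userId, CameraControlRequestResult result) {
        if (result == CameraControlRequestResult_Approve) {
            // Ignore approvals that do not match a pending request
            if (GetState(userId) == State::Pending) {
                m_states[userId] = State::Granted;
            }
        } else {
            m_states.erase(userId);  // Decline and Revoke both reset to Idle
        }
    }

    // Call after GiveUpControlRemoteCamera()
    void OnReleased(unsigned int userId) { m_states.erase(userId); }

    State GetState(unsigned int userId) const {
        const auto it = m_states.find(userId);
        return it == m_states.end() ? State::Idle : it->second;
    }

private:
    std::unordered_map<unsigned int, State> m_states;
};
```

Treat the tracker as UI state only; `CanControlCamera()` remains the check to make before moving the camera.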

---

## 2. Video Order Control (ISetVideoOrderHelper) - Windows Only

Set the gallery-view video order in a single batch, for example to place the host and presenters in the first slots.

### Get the Helper

```cpp
#if defined(WIN32)
IMeetingVideoController* videoCtrl = meetingService->GetMeetingVideoController();
if (!videoCtrl) return;

ISetVideoOrderHelper* orderHelper = videoCtrl->GetSetVideoOrderHelper();
if (!orderHelper) return;
#endif
```

### Set Video Order (Transaction Pattern)

```cpp
#if defined(WIN32)
// Step 1: Begin the transaction (clears any previously prepared order)
SDKError err = orderHelper->SetVideoOrderTransactionBegin();
if (err != SDKERR_SUCCESS) return;

// Step 2: Assign users to positions (0-based, 49 positions: 0 through 48)
// Position 0 is the first slot in the gallery
orderHelper->AddVideoToOrder(hostUserId, 0);      // Host at position 0
orderHelper->AddVideoToOrder(presenter1Id, 1);    // Presenter at position 1
orderHelper->AddVideoToOrder(presenter2Id, 2);    // Another presenter at position 2
// ... add more as needed

// Step 3: Commit the transaction
err = orderHelper->SetVideoOrderTransactionCommit();
if (err != SDKERR_SUCCESS) {
    // Commit failed
}
#endif
```
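When the desired order is already a list of user IDs, the three steps can be wrapped in one function that uses each index as the position. This is a minimal sketch: `ApplyVideoOrder` and `SDKERR_EXAMPLE_FAILURE` are hypothetical names, and the `SDKError` enum is a stand-in for the SDK definition. Like the snippet above, it does not inspect the result of `AddVideoToOrder`; check the headers for its return type.

```cpp
#include <cstddef>
#include <vector>

// Stand-in for the SDK enum (assumption). Remove when building against the SDK.
enum SDKError { SDKERR_SUCCESS = 0, SDKERR_EXAMPLE_FAILURE };

constexpr std::size_t kMaxOrderedVideos = 49;

// Hypothetical helper. OrderHelper would be ISetVideoOrderHelper in real code.
// Returns true only if both Begin and Commit succeed.
template <typename OrderHelper>
bool ApplyVideoOrder(OrderHelper& helper, const std::vector<unsigned int>& userIds) {
    // Validate before opening a transaction
    if (userIds.empty() || userIds.size() > kMaxOrderedVideos) {
        return false;
    }
    if (helper.SetVideoOrderTransactionBegin() != SDKERR_SUCCESS) {
        return false;
    }
    // Using the index as the position guarantees that positions are unique
    for (std::size_t i = 0; i < userIds.size(); ++i) {
        helper.AddVideoToOrder(userIds[i], static_cast<unsigned int>(i));
    }
    return helper.SetVideoOrderTransactionCommit() == SDKERR_SUCCESS;
}
```

The earlier arrangement then becomes `ApplyVideoOrder(*orderHelper, {hostUserId, presenter1Id, presenter2Id});`.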

### Important Notes

- At most 49 users can be ordered
- If the same position is assigned to multiple users, only the last assignment applies
- Call `SetVideoOrderTransactionBegin()` before adding users
- Only the host or a co-host can set the video order for all participants
- Use `EnableFollowHostVideoOrder()` to make participants follow the host's order
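The position rules above can be modeled locally to preview an order before committing it. This sketch only mirrors the stated rules (49 positions, last assignment wins) and does not call the SDK. `Assignment` and `PreviewVideoOrder` are hypothetical names.

```cpp
#include <map>
#include <vector>

// Hypothetical type: one planned AddVideoToOrder(userId, position) call
struct Assignment {
    unsigned int userId;
    unsigned int position;
};

// Hypothetical helper: returns position -> userId, sorted by position
std::map<unsigned int, unsigned int> PreviewVideoOrder(
    const std::vector<Assignment>& assignments) {
    constexpr unsigned int kPositionCount = 49;  // Valid positions: 0 through 48
    std::map<unsigned int, unsigned int> byPosition;
    for (const Assignment& a : assignments) {
        if (a.position >= kPositionCount) {
            continue;  // Outside the 49 positions, so left out of this preview
        }
        byPosition[a.position] = a.userId;  // Overwrite: the last assignment wins
    }
    return byPosition;
}
```

For the input `{{101, 0}, {102, 1}, {103, 1}}`, the preview places user 101 at position 0 and user 103 at position 1; user 102 is overwritten.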

### Follow Host Video Order

```cpp
// Check whether the feature is supported
if (videoCtrl->IsSupportFollowHostVideoOrder()) {
    // Enable following the host's video order
    videoCtrl->EnableFollowHostVideoOrder(true);

    // Check whether following is currently on
    bool isFollowing = videoCtrl->IsFollowHostVideoOrderOn();
}

// Get the current video order list
IList<unsigned int>* orderList = videoCtrl->GetVideoOrderList();
if (orderList) {
    for (int i = 0; i < orderList->GetCount(); i++) {
        unsigned int userId = orderList->GetItem(i);
        // Process ordered user IDs
    }
}
```
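If the order is needed later (for example, on the next UI refresh), you can copy the IDs instead of keeping the `IList` pointer. `CopyUserIds` is a hypothetical helper that relies only on the `GetCount()` and `GetItem()` calls shown above.

```cpp
#include <cstddef>
#include <vector>

// Hypothetical helper. List would be IList<unsigned int> in real code.
// The list is read but never deleted here.
template <typename List>
std::vector<unsigned int> CopyUserIds(List* list) {
    std::vector<unsigned int> ids;
    if (!list) {
        return ids;  // A null list yields an empty vector
    }
    const int count = list->GetCount();
    if (count > 0) {
        ids.reserve(static_cast<std::size_t>(count));
    }
    for (int i = 0; i < count; ++i) {
        ids.push_back(list->GetItem(i));
    }
    return ids;
}
```

Usage: `std::vector<unsigned int> order = CopyUserIds(videoCtrl->GetVideoOrderList());`.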

---

## 3. Local Camera Control (ICameraController) - Windows Only

Control the local user's camera device settings.

### Get the Helper

```cpp
#if defined(WIN32)
IMeetingVideoController* videoCtrl = meetingService->GetMeetingVideoController();
if (!videoCtrl) return;

ICameraController* cameraCtrl = videoCtrl->GetMyCameraController();
if (!cameraCtrl) return;

// ICameraController provides device-level camera control
// (Interface details depend on SDK version - check headers)
#endif
```

---

## Video Order Callbacks

```cpp
class MyVideoEventHandler : public IMeetingVideoCtrlEvent {
public:
    void onHostVideoOrderUpdated(IList<unsigned int>* orderList) override {
        // Host changed the video order
        // Update UI to reflect new order
        if (orderList) {
            for (int i = 0; i < orderList->GetCount(); i++) {
                unsigned int userId = orderList->GetItem(i);
                // Reorder video tiles accordingly
            }
        }
    }
    
    void onLocalVideoOrderUpdated(IList<unsigned int>* localOrderList) override {
        // Local video order changed (user's personal arrangement)
    }
    
    void onFollowHostVideoOrderChanged(bool bFollow) override {
        // Following host video order setting changed
        if (bFollow) {
            // Now following host's order
        } else {
            // Using local order
        }
    }
    
    // ... other callback implementations
};
```
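Together, these three callbacks determine which order a custom UI should render: the host's order while following is on, and the local order otherwise. A minimal sketch of that selection follows, assuming each handler first copies its `IList` into a `std::vector`. `VideoOrderState` and its methods are hypothetical, not SDK API.

```cpp
#include <utility>
#include <vector>

// Hypothetical cache of the latest values reported by the order callbacks
class VideoOrderState {
public:
    using Order = std::vector<unsigned int>;

    // Call from onHostVideoOrderUpdated with a copy of the list
    void SetHostOrder(Order order) { m_hostOrder = std::move(order); }

    // Call from onLocalVideoOrderUpdated with a copy of the list
    void SetLocalOrder(Order order) { m_localOrder = std::move(order); }

    // Call from onFollowHostVideoOrderChanged
    void SetFollowHost(bool follow) { m_followHost = follow; }

    // The order the UI should render right now
    const Order& EffectiveOrder() const {
        return m_followHost ? m_hostOrder : m_localOrder;
    }

private:
    Order m_hostOrder;
    Order m_localOrder;
    bool m_followHost = false;  // Assumed initial value
};
```

Caching both orders means the layout can switch immediately when the follow setting changes. The initial flag can be seeded from `IsFollowHostVideoOrderOn()`.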

---

## Complete Example: Camera Control Flow

```cpp
class CameraControlManager : public IMeetingVideoCtrlEvent {
private:
    IMeetingVideoController* m_videoCtrl = nullptr;
    IMeetingCameraHelper* m_currentCameraHelper = nullptr;
    
public:
    void Initialize(IMeetingService* meetingService) {
        m_videoCtrl = meetingService->GetMeetingVideoController();
        if (m_videoCtrl) {
            m_videoCtrl->SetEvent(this);
        }
    }
    
    void RequestCameraControl(unsigned int targetUserId) {
        if (!m_videoCtrl) return;
        
        m_currentCameraHelper = m_videoCtrl->GetMeetingCameraHelper(targetUserId);
        if (!m_currentCameraHelper) {
            // User not found or no controllable camera
            return;
        }
        
        if (m_currentCameraHelper->CanControlCamera()) {
            // Already have control
            OnCameraControlGranted();
        } else {
            // Request control
            m_currentCameraHelper->RequestControlRemoteCamera();
        }
    }
    
    void OnCameraControlGranted() {
        // Now can control camera
        // Example: Center the camera
        m_currentCameraHelper->TurnLeft(30);
        m_currentCameraHelper->TurnUp(20);
    }
    
    void ReleaseCameraControl() {
        if (m_currentCameraHelper) {
            m_currentCameraHelper->GiveUpControlRemoteCamera();
            m_currentCameraHelper = nullptr;
        }
    }
    
    // IMeetingVideoCtrlEvent implementations
    void onCameraControlRequestResult(unsigned int userId, 
                                      CameraControlRequestResult result) override {
        if (result == CameraControlRequestResult_Approve) {
            OnCameraControlGranted();
        } else {
            m_currentCameraHelper = nullptr;
        }
    }
    
    void onCameraControlRequestReceived(unsigned int userId,
                                        CameraControlRequestType requestType,
                                        ICameraControlRequestHandler* pHandler) override {
        // Auto-approve camera control requests
        if (requestType == CameraControlRequestType_RequestControl) {
            pHandler->Approve();
        }
    }
    
    // ... implement other required callbacks
    void onUserVideoStatusChange(unsigned int userId, VideoStatus status) override {}
    void onSpotlightedUserListChangeNotification(IList<unsigned int>* lst) override {}
    void onHostRequestStartVideo(IRequestStartVideoHandler* handler) override {}
    void onActiveSpeakerVideoUserChanged(unsigned int userid) override {}
    void onActiveVideoUserChanged(unsigned int userid) override {}
    void onHostVideoOrderUpdated(IList<unsigned int>* orderList) override {}
    void onLocalVideoOrderUpdated(IList<unsigned int>* localOrderList) override {}
    void onFollowHostVideoOrderChanged(bool bFollow) override {}
    void onUserVideoQualityChanged(VideoConnectionQuality quality, unsigned int userid) override {}
    void onVideoAlphaChannelStatusChanged(bool isAlphaModeOn) override {}
};
```
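The manager above approves every incoming request. To restrict who can move the local camera, one option is to consult an allowlist before answering. This is a minimal sketch: `AnswerControlRequest` and the allowlist are hypothetical, and it uses only the `Approve()` and `Decline()` calls shown earlier.

```cpp
#include <unordered_set>

// Hypothetical helper. Handler would be ICameraControlRequestHandler in real code.
// Returns true if the request was approved.
template <typename Handler>
bool AnswerControlRequest(unsigned int requesterId,
                          Handler* handler,
                          const std::unordered_set<unsigned int>& allowedUserIds) {
    if (!handler) {
        return false;  // Nothing to answer
    }
    if (allowedUserIds.count(requesterId) > 0) {
        handler->Approve();
        return true;
    }
    handler->Decline();  // Answer explicitly instead of ignoring the request
    return false;
}
```

Call it from `onCameraControlRequestReceived` in place of the direct `Approve()` call, passing the callback's `userId` and `pHandler`.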

---

## Related Documentation

- [Singleton Hierarchy](../concepts/singleton-hierarchy.md) - Complete navigation map
- [SDK Architecture Pattern](../concepts/sdk-architecture-pattern.md) - Universal 3-step pattern
