# Deployment Guide

## Overview

When releasing or publishing your Meeting SDK app:
1. Include the SDK files from `\bin`
2. Include the required Microsoft VC++ runtime libraries
3. Do NOT re-sign the protected SDK files
4. Run the cleanup command (`cptinstall.exe -uninstall`) when upgrading from an older version

---

## Required SDK Files

**Development** requires files from:
- `\lib` - Link libraries
- `\h` - Header files
- `\bin` - Runtime DLLs and executables

**Deployment/Release** requires only files from:
- `\bin` - Runtime DLLs and executables (copy to your app's directory)
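
The release copy can be sketched as a small staging step in a build script. This minimal example assumes `bin`, `h`, and `lib` sit under one SDK root folder; the function and parameter names are hypothetical.

```python
import shutil
from pathlib import Path


# Hypothetical helper; assumes sdk_root contains the bin, h, and lib folders.
def stage_sdk_runtime(sdk_root: Path, app_dir: Path) -> None:
    """Copy the contents of the SDK's bin folder into app_dir."""
    # Only bin is copied; h and lib are needed at build time, not in a release.
    # dirs_exist_ok (Python 3.8+) keeps files already in app_dir, such as your own .exe.
    shutil.copytree(sdk_root / "bin", app_dir, dirs_exist_ok=True)
```

Copying the whole tree rather than only `*.dll` also brings along executables and subdirectories such as `aomhost`.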

---

## Protected Files (DO NOT Re-sign)

These files **must not be re-signed or given additional digital signatures**. Doing so causes **Error 105035** and fatal errors:

```
CptControl.exe
CptHost.exe
CptInstall.exe
CptService.exe
CptShare.dll
zzhost.dll
zzplugin.dll
aomhost64.exe
```

**Solution**: Exclude these files from the code signing step of your build or deployment process.
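
One way to apply the exclusion is to filter the file list before it reaches your signing tool. This sketch assumes your process signs every `.exe` and `.dll` under the app directory; `files_to_sign` is a hypothetical helper name.

```python
from pathlib import Path

# Stored in lowercase because Windows file names are case-insensitive by default.
PROTECTED_FILES = {
    "cptcontrol.exe", "cpthost.exe", "cptinstall.exe", "cptservice.exe",
    "cptshare.dll", "zzhost.dll", "zzplugin.dll", "aomhost64.exe",
}


# Hypothetical helper; assumes every .exe and .dll is a signing candidate.
def files_to_sign(app_dir: Path) -> list[Path]:
    """Return the binaries under app_dir, minus the protected SDK files."""
    return sorted(
        path
        for path in app_dir.rglob("*")  # recurse so subdirectories are filtered too
        if path.is_file()
        and path.suffix.lower() in {".exe", ".dll"}
        and path.name.lower() not in PROTECTED_FILES
    )
```

A stricter alternative is to sign an explicit list of only the binaries you build yourself, which leaves all third-party files untouched.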

---

## Microsoft VC++ Runtime Libraries

You must distribute the Microsoft Visual C++ runtime libraries that match your app's architecture (x64, x86, or ARM64).
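
Most runtime DLLs have the same file name on every architecture, so the name alone does not show which build you have. As a minimal sketch, the machine field in a binary's PE header identifies its architecture; `pe_architecture` is a hypothetical helper, not part of the SDK.

```python
import struct
from pathlib import Path

# Machine values defined by the PE/COFF format.
MACHINE_TYPES = {0x014C: "x86", 0x8664: "x64", 0xAA64: "arm64"}


# Hypothetical helper; assumes path points to a native .exe or .dll.
def pe_architecture(path: Path) -> str:
    """Return the architecture recorded in a PE file's header."""
    with path.open("rb") as f:
        if f.read(2) != b"MZ":
            raise ValueError(f"{path} has no DOS header")
        # The DOS header stores the offset of the PE header at 0x3C.
        f.seek(0x3C)
        (pe_offset,) = struct.unpack("<I", f.read(4))
        # The PE header starts with a 4-byte signature, then the 2-byte machine field.
        f.seek(pe_offset)
        signature, machine = struct.unpack("<4sH", f.read(6))
    if signature != b"PE\0\0":
        raise ValueError(f"{path} has no PE signature")
    return MACHINE_TYPES.get(machine, "unknown")
```

Running it on your app's `.exe` tells you which DLL list applies.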

### x64 Architecture (Most Common)

**Remove** the `bin/aomhost` directory, then copy these DLLs to the same directory as the SDK DLLs:

```
concrt140.dll
msvcp140.dll
msvcp140_1.dll
msvcp140_2.dll
msvcp140_codecvt_ids.dll
vccorlib140.dll
vcruntime140.dll
vcruntime140_1.dll
api-ms-win-core-console-l1-1-0.dll
api-ms-win-core-console-l1-2-0.dll
api-ms-win-core-datetime-l1-1-0.dll
api-ms-win-core-debug-l1-1-0.dll
api-ms-win-core-errorhandling-l1-1-0.dll
api-ms-win-core-file-l1-1-0.dll
api-ms-win-core-file-l1-2-0.dll
api-ms-win-core-file-l2-1-0.dll
api-ms-win-core-handle-l1-1-0.dll
api-ms-win-core-heap-l1-1-0.dll
api-ms-win-core-interlocked-l1-1-0.dll
api-ms-win-core-libraryloader-l1-1-0.dll
api-ms-win-core-localization-l1-2-0.dll
api-ms-win-core-memory-l1-1-0.dll
api-ms-win-core-namedpipe-l1-1-0.dll
api-ms-win-core-processenvironment-l1-1-0.dll
api-ms-win-core-processthreads-l1-1-0.dll
api-ms-win-core-processthreads-l1-1-1.dll
api-ms-win-core-profile-l1-1-0.dll
api-ms-win-core-rtlsupport-l1-1-0.dll
api-ms-win-core-string-l1-1-0.dll
api-ms-win-core-synch-l1-1-0.dll
api-ms-win-core-synch-l1-2-0.dll
api-ms-win-core-sysinfo-l1-1-0.dll
api-ms-win-core-timezone-l1-1-0.dll
api-ms-win-core-util-l1-1-0.dll
api-ms-win-crt-conio-l1-1-0.dll
api-ms-win-crt-convert-l1-1-0.dll
api-ms-win-crt-environment-l1-1-0.dll
api-ms-win-crt-filesystem-l1-1-0.dll
api-ms-win-crt-heap-l1-1-0.dll
api-ms-win-crt-locale-l1-1-0.dll
api-ms-win-crt-math-l1-1-0.dll
api-ms-win-crt-multibyte-l1-1-0.dll
api-ms-win-crt-private-l1-1-0.dll
api-ms-win-crt-process-l1-1-0.dll
api-ms-win-crt-runtime-l1-1-0.dll
api-ms-win-crt-stdio-l1-1-0.dll
api-ms-win-crt-string-l1-1-0.dll
api-ms-win-crt-time-l1-1-0.dll
api-ms-win-crt-utility-l1-1-0.dll
ucrtbase.dll
```

### x86 Architecture (32-bit)

Copy these DLLs to **both** the `bin` and `bin/aomhost` directories:

```
concrt140.dll
msvcp140.dll
msvcp140_1.dll
msvcp140_2.dll
msvcp140_codecvt_ids.dll
vccorlib140.dll
vcruntime140.dll
api-ms-win-core-console-l1-1-0.dll
api-ms-win-core-console-l1-2-0.dll
api-ms-win-core-datetime-l1-1-0.dll
api-ms-win-core-debug-l1-1-0.dll
api-ms-win-core-errorhandling-l1-1-0.dll
api-ms-win-core-file-l1-1-0.dll
api-ms-win-core-file-l1-2-0.dll
api-ms-win-core-file-l2-1-0.dll
api-ms-win-core-handle-l1-1-0.dll
api-ms-win-core-heap-l1-1-0.dll
api-ms-win-core-interlocked-l1-1-0.dll
api-ms-win-core-libraryloader-l1-1-0.dll
api-ms-win-core-localization-l1-2-0.dll
api-ms-win-core-memory-l1-1-0.dll
api-ms-win-core-namedpipe-l1-1-0.dll
api-ms-win-core-processenvironment-l1-1-0.dll
api-ms-win-core-processthreads-l1-1-0.dll
api-ms-win-core-processthreads-l1-1-1.dll
api-ms-win-core-profile-l1-1-0.dll
api-ms-win-core-rtlsupport-l1-1-0.dll
api-ms-win-core-string-l1-1-0.dll
api-ms-win-core-synch-l1-1-0.dll
api-ms-win-core-synch-l1-2-0.dll
api-ms-win-core-sysinfo-l1-1-0.dll
api-ms-win-core-timezone-l1-1-0.dll
api-ms-win-core-util-l1-1-0.dll
api-ms-win-crt-conio-l1-1-0.dll
api-ms-win-crt-convert-l1-1-0.dll
api-ms-win-crt-environment-l1-1-0.dll
api-ms-win-crt-filesystem-l1-1-0.dll
api-ms-win-crt-heap-l1-1-0.dll
api-ms-win-crt-locale-l1-1-0.dll
api-ms-win-crt-math-l1-1-0.dll
api-ms-win-crt-multibyte-l1-1-0.dll
api-ms-win-crt-private-l1-1-0.dll
api-ms-win-crt-process-l1-1-0.dll
api-ms-win-crt-runtime-l1-1-0.dll
api-ms-win-crt-stdio-l1-1-0.dll
api-ms-win-crt-string-l1-1-0.dll
api-ms-win-crt-time-l1-1-0.dll
api-ms-win-crt-utility-l1-1-0.dll
ucrtbase.dll
API-MS-Win-core-xstate-l2-1-0.dll
```

### ARM64 Architecture

**Remove** the `bin/aomhost` directory, then copy these DLLs to the same directory as the SDK DLLs:

```
msvcp140.dll
msvcp140_1.dll
msvcp140_2.dll
msvcp140_atomic_wait.dll
msvcp140_codecvt_ids.dll
vccorlib140.dll
vcruntime140.dll
concrt140.dll
```
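
The x64, x86, and ARM64 rules differ only in the DLL list and in how `aomhost` is handled, so they can be sketched as one function. It assumes you have gathered the runtime DLLs for the target architecture into a single folder (`runtime_dir`) and pass the matching list as `dll_names`; all names are hypothetical.

```python
import shutil
from collections.abc import Sequence
from pathlib import Path


# Hypothetical helper; assumes runtime_dir holds the DLLs built for arch.
def stage_vc_runtime(
    arch: str, runtime_dir: Path, dll_names: Sequence[str], bin_dir: Path
) -> None:
    """Copy the VC++ runtime DLLs into bin_dir following the per-architecture rules."""
    aomhost = bin_dir / "aomhost"
    if arch == "x86":
        # x86 keeps aomhost and needs the DLLs in both folders.
        targets = [bin_dir, aomhost]
    elif arch in ("x64", "arm64"):
        # x64 and ARM64 remove aomhost before copying.
        if aomhost.exists():
            shutil.rmtree(aomhost)
        targets = [bin_dir]
    else:
        raise ValueError(f"unsupported architecture: {arch}")

    for target in targets:
        target.mkdir(parents=True, exist_ok=True)
        for name in dll_names:
            # Raises FileNotFoundError if a listed DLL is absent from runtime_dir.
            shutil.copy2(runtime_dir / name, target / name)
```

Point `bin_dir` at a staging copy rather than the original SDK folder, since the x64 and ARM64 branches delete `aomhost`.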

---

## Upgrade Installation

When users upgrade from an older version of your app, run this command **with administrator privileges** before installing the new version:

```cmd
cptinstall.exe -uninstall
```

This unregisters the old CPT components so that the share function keeps working for users who had an older package installed.
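
An upgrade script might wrap the command with a privilege check, as in this sketch. The caller passes the path to `cptinstall.exe`, and the function names are hypothetical.

```python
import ctypes
import subprocess
from pathlib import Path


def cleanup_command(cptinstall_path: Path) -> list[str]:
    """Build the argument list for the cleanup command."""
    return [str(cptinstall_path), "-uninstall"]


def run_upgrade_cleanup(cptinstall_path: Path) -> bool:
    """Run the cleanup; return False when cptinstall.exe is not at the given path."""
    command = cleanup_command(cptinstall_path)
    if not Path(command[0]).is_file():
        return False
    # ctypes.windll exists only on Windows.
    if not ctypes.windll.shell32.IsUserAnAdmin():
        raise PermissionError("run the upgrade with administrator privileges")
    subprocess.run(command)
    return True
```

Call it before installing the new version.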

---

## Visual Studio Project Configuration

### Output Directory
Set to the `bin` folder:
- Configuration Properties → General → Output Directory: `...\bin`

### Include Directories
- Configuration Properties → VC++ Directories → Include Directories: `...\h`

### Library Directories
- Configuration Properties → VC++ Directories → Library Directories: `...\lib`

### Linker Output
- Configuration Properties → Linker → General → Output File: Path where the `.exe` should be written

### Debug Information (Release builds)
- Configuration Properties → C/C++ → General → Debug Information Format: `None`
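
The same settings can be kept in an MSBuild property sheet instead of being entered by hand. This sketch generates one, assuming `bin`, `h`, and `lib` share a parent folder (`sdk_root`) and that the `.exe` goes in the output directory; `render_props` is a hypothetical helper.

```python
from xml.sax.saxutils import escape

# Assumption: the .exe is written to the output directory under its default name.
PROPS_TEMPLATE = r"""<?xml version="1.0" encoding="utf-8"?>
<Project xmlns="http://schemas.microsoft.com/developer/msbuild/2003">
  <PropertyGroup>
    <OutDir>{root}\bin\</OutDir>
    <IncludePath>{root}\h;$(IncludePath)</IncludePath>
    <LibraryPath>{root}\lib;$(LibraryPath)</LibraryPath>
  </PropertyGroup>
  <ItemDefinitionGroup>
    <Link>
      <OutputFile>$(OutDir)$(TargetName)$(TargetExt)</OutputFile>
    </Link>
  </ItemDefinitionGroup>
  <ItemDefinitionGroup Condition="'$(Configuration)'=='Release'">
    <ClCompile>
      <DebugInformationFormat>None</DebugInformationFormat>
    </ClCompile>
  </ItemDefinitionGroup>
</Project>
"""


# Hypothetical helper; assumes sdk_root has no trailing backslash.
def render_props(sdk_root: str) -> str:
    """Return property sheet XML pointing at sdk_root."""
    # Escape characters such as & that are legal in paths but not in XML text.
    return PROPS_TEMPLATE.format(root=escape(sdk_root))
```

Save the result as a `.props` file and add it through Property Manager. Values set directly in the project take precedence over the sheet.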

---

## Deployment Checklist

- [ ] Copy the SDK files from `\bin` to the app directory
- [ ] Copy the VC++ runtime DLLs for your architecture
- [ ] For x64/ARM64: Remove the `bin/aomhost` directory
- [ ] For x86: Copy the runtime DLLs to both `bin` and `bin/aomhost`
- [ ] Exclude the protected files from code signing
- [ ] Test on a clean machine without Visual Studio installed
- [ ] Run `cptinstall.exe -uninstall` as part of the upgrade process
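
The runtime DLL and `aomhost` items in the checklist can be verified automatically before packaging. This sketch assumes `dll_names` is the runtime list for your architecture; `check_layout` is a hypothetical helper.

```python
from collections.abc import Sequence
from pathlib import Path


# Hypothetical helper; assumes arch is "x86", "x64", or "arm64".
def check_layout(bin_dir: Path, arch: str, dll_names: Sequence[str]) -> list[str]:
    """Return the layout problems found; an empty list means the checks passed."""
    aomhost = bin_dir / "aomhost"
    problems = []
    if arch in ("x64", "arm64") and aomhost.exists():
        problems.append(f"remove {aomhost} for {arch}")

    # x86 needs the runtime DLLs in both folders; other architectures only in bin.
    folders = [bin_dir, aomhost] if arch == "x86" else [bin_dir]
    for folder in folders:
        # Compare in lowercase to match default Windows file name semantics.
        present = {p.name.lower() for p in folder.iterdir()} if folder.is_dir() else set()
        for name in dll_names:
            if name.lower() not in present:
                problems.append(f"missing {name} in {folder}")
    return problems
```

This only checks that files are present, so it does not replace the test on a clean machine.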

---

## Common Deployment Issues

### "Missing DLL" errors
- **Cause**: The VC++ runtime libraries are not included
- **Fix**: Copy all runtime DLLs required for your architecture to the app directory

### Error 105035
- **Cause**: Protected SDK files were re-signed
- **Fix**: Don't sign `CptControl.exe`, `CptHost.exe`, `CptInstall.exe`, `CptService.exe`, `CptShare.dll`, `zzhost.dll`, `zzplugin.dll`, or `aomhost64.exe`
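
Signing changes a file's bytes, so comparing the shipped copies with the originals can show whether a protected file was modified. This sketch assumes you still have an unmodified SDK `bin` folder and that the app directory mirrors its layout; the function name is hypothetical.

```python
import filecmp
from pathlib import Path

PROTECTED_FILES = {
    "cptcontrol.exe", "cpthost.exe", "cptinstall.exe", "cptservice.exe",
    "cptshare.dll", "zzhost.dll", "zzplugin.dll", "aomhost64.exe",
}


# Hypothetical helper; assumes app_dir uses the same relative paths as sdk_bin.
def modified_protected_files(sdk_bin: Path, app_dir: Path) -> list[Path]:
    """Return shipped protected files whose contents differ from the SDK originals."""
    modified = []
    for original in sorted(sdk_bin.rglob("*")):
        if not original.is_file() or original.name.lower() not in PROTECTED_FILES:
            continue
        shipped = app_dir / original.relative_to(sdk_bin)
        # Files that were not shipped (for example, a removed aomhost folder) are skipped.
        # shallow=False compares contents instead of trusting size and timestamp.
        if shipped.is_file() and not filecmp.cmp(original, shipped, shallow=False):
            modified.append(shipped)
    return modified
```

Replace any file it reports with the original from the SDK package.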

### Share function not working after upgrade
- **Cause**: Old CPT components are still registered
- **Fix**: Run `cptinstall.exe -uninstall` with administrator privileges before installing the new version

### App works on dev machine but not on target
- **Cause**: The target machine is missing the VC++ runtime
- **Fix**: Either bundle the runtime DLLs or require users to install the VC++ 2019 Redistributable

---

## Alternative: Install VC++ Redistributable

Instead of bundling DLLs, you can require users to install the **Microsoft Visual C++ 2019 Redistributable**:
- [Download VC++ Redistributable](https://docs.microsoft.com/en-us/cpp/windows/latest-supported-vc-redist)

However, bundling the DLLs gives you more control and ensures compatibility.
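
If you rely on the redistributable, your installer needs a way to detect it. This sketch reads the version the redistributable records in the registry and treats 14.20 (the first Visual Studio 2019 toolset version) as the minimum; that threshold is an assumption derived from the 2019 requirement, and the function names are hypothetical.

```python
from typing import Optional

RUNTIMES_KEY = r"SOFTWARE\Microsoft\VisualStudio\14.0\VC\Runtimes"
# Assumption: any 2019 or later runtime (14.20+) is sufficient.
MINIMUM_VERSION = (14, 20)


def installed_runtime_version(arch: str) -> Optional[tuple[int, int]]:
    """Return (major, minor) for "x86", "x64", or "arm64", or None if not installed."""
    import winreg  # Windows-only module, imported here so the file loads elsewhere

    # KEY_WOW64_32KEY selects the 32-bit registry view (Wow6432Node on 64-bit Windows).
    access = winreg.KEY_READ | winreg.KEY_WOW64_32KEY
    path = RUNTIMES_KEY + "\\" + arch
    try:
        with winreg.OpenKey(winreg.HKEY_LOCAL_MACHINE, path, 0, access) as key:
            major, _ = winreg.QueryValueEx(key, "Major")
            minor, _ = winreg.QueryValueEx(key, "Minor")
    except FileNotFoundError:
        return None
    return major, minor


def runtime_is_sufficient(version: Optional[tuple[int, int]]) -> bool:
    """Return True if a runtime is installed and meets the minimum version."""
    return version is not None and version >= MINIMUM_VERSION
```

For an x64 build, `runtime_is_sufficient(installed_runtime_version("x64"))` indicates whether the installer can skip the redistributable.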

---

## Related Documentation

- [Build Errors Guide](../troubleshooting/build-errors.md) - Project setup
- [Common Issues](../troubleshooting/common-issues.md) - Error 105035 details
- [Authentication Pattern](../examples/authentication-pattern.md) - Complete working code

---

**Last Updated**: Based on Zoom Windows Meeting SDK v6.7.2.26830
