# Virtual Method Implementation Guide

## Overview

Zoom SDK event interfaces are abstract classes, so your listener must implement ALL of their pure virtual methods, including the platform-specific ones. If even one method is missing, the listener stays abstract and the compiler rejects any attempt to instantiate it.

This guide shows how to find required methods and implement them correctly.

---

## Critical Rules

1. **Implement ALL pure virtual methods** - No exceptions
2. **Include WIN32-conditional methods** - Methods inside `#if defined(WIN32)` blocks are required whenever `WIN32` is defined
3. **SDK version matters** - Different versions have different required methods
4. **Use exact signatures** - Parameter names can differ, but types and order must match exactly
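
Rules 1 and 4 are plain C++ behavior, so they can be checked without the SDK. A minimal sketch, assuming a hypothetical two-method interface (`IDemoEvent` and both listeners are stand-ins, not Zoom SDK types):

```cpp
#include <type_traits>

// Hypothetical stand-in for an SDK event interface
class IDemoEvent {
public:
    virtual ~IDemoEvent() {}
    virtual void onStarted(int code) = 0;
    virtual void onStopped() = 0;
};

// Rule 1: onStopped() is missing, so this class is still abstract
class PartialListener : public IDemoEvent {
public:
    void onStarted(int) override {}
};

// Rule 4: the parameter is renamed (code -> result) but its type matches
class CompleteListener : public IDemoEvent {
public:
    void onStarted(int result) override { lastResult = result; }
    void onStopped() override {}
    int lastResult = 0;
};

static_assert(std::is_abstract<PartialListener>::value, "one method is still missing");
static_assert(!std::is_abstract<CompleteListener>::value, "all methods are implemented");
```

Placing the same `!std::is_abstract` check right below your own listener class reports a missing method at the class definition instead of at the first place you create an instance.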

---

## How to Find Required Methods

### Method 1: Grep the SDK Headers

```bash
# Find all pure virtual methods (ending with = 0)
grep "= 0" SDK/x64/h/*.h

# Find methods in specific interface
grep "= 0" SDK/x64/h/auth_service_interface.h
grep "= 0" SDK/x64/h/meeting_service_interface.h
```
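
Grepping a whole header lists the methods of every interface it declares. To narrow the output to one class, a minimal sketch follows. The `pure_virtuals` helper is hypothetical, and it assumes each declaration fits on one line and the class ends with `};` at the start of a line:

```bash
# Hypothetical helper: print the pure virtual methods of one class
# Usage: pure_virtuals <header> <class>
# Assumes single-line declarations and a closing "};" in column 1
pure_virtuals() {
    # The start pattern skips forward declarations ("class X;") and longer names ("class XEvent")
    sed -nE "/class $2([^A-Za-z0-9_;][^;]*)?\$/,/^[}];/p" "$1" |
        grep -E 'virtual.*=[[:space:]]*0[[:space:]]*;'
}
```

For example, `pure_virtuals SDK/x64/h/auth_service_interface.h IAuthServiceEvent` prints only the callbacks your auth listener has to override.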

### Method 2: Read Compiler Errors

When you forget to implement a method, the compiler tells you:

```
error C2259: 'AuthServiceEventListener': cannot instantiate abstract class
note: see declaration of 'AuthServiceEventListener'
note: due to following members:
'void IAuthServiceEvent::onNotificationServiceStatus(SDKNotificationServiceStatus,SDKNotificationServiceError)': 
  is abstract at auth_service_interface.h(256)
```

This tells you:
- **Method name**: `onNotificationServiceStatus`
- **Parameter types**: `SDKNotificationServiceStatus`, `SDKNotificationServiceError` (the error omits parameter names)
- **Location**: Line 256 in `auth_service_interface.h`

### Method 3: Read the Header Files Manually

Open the interface header and look for methods marked with `= 0` (this excerpt is abridged and shows only two of them):

```cpp
class IAuthServiceEvent {
public:
    virtual ~IAuthServiceEvent() {}
    virtual void onAuthenticationReturn(AuthResult ret) = 0;  // <-- REQUIRED (= 0)
    virtual void onLogout() = 0;  // <-- REQUIRED (= 0)
};
```

---

## Complete Method Lists

### IAuthServiceEvent (6 methods required)

**File**: `SDK/x64/h/auth_service_interface.h` (lines 217-258 in v6.7.2.26830)

```cpp
class AuthServiceEventListener : public IAuthServiceEvent {
public:
    // Method 1: Authentication result (JWT token validation)
    void onAuthenticationReturn(AuthResult ret) override;
    
    // Method 2: Login result with fail reason (for user login, not JWT)
    void onLoginReturnWithReason(LOGINSTATUS ret, IAccountInfo* pAccountInfo, LoginFailReason reason) override;
    
    // Method 3: Logout notification
    void onLogout() override;
    
    // Method 4: Zoom identity expired (need to regenerate token)
    void onZoomIdentityExpired() override;
    
    // Method 5: Zoom auth identity expiring soon (10 minutes warning)
    void onZoomAuthIdentityExpired() override;
    
    // Method 6: WIN32 ONLY - Notification service status
#if defined(WIN32)
    void onNotificationServiceStatus(SDKNotificationServiceStatus status, SDKNotificationServiceError error) override;
#endif
};
```

**Important notes**:
- Methods 1-5 are cross-platform
- Method 6 is Windows-only but **MUST** be implemented on Windows
- For JWT auth, only `onAuthenticationReturn` fires; others are for user login

---

### IMeetingServiceEvent (9 methods required)

**File**: `SDK/x64/h/meeting_service_interface.h` (lines 830-897 in v6.7.2.26830)

```cpp
class MeetingServiceEventListener : public IMeetingServiceEvent {
public:
    // Method 1: Meeting status changed (joined, ended, failed, etc.)
    void onMeetingStatusChanged(MeetingStatus status, int iResult) override;
    
    // Method 2: Meeting statistics warning (network issues, etc.)
    void onMeetingStatisticsWarningNotification(StatisticsWarningType type) override;
    
    // Method 3: Meeting parameters (right before meeting starts)
    void onMeetingParameterNotification(const MeetingParameter* meeting_param) override;
    
    // Method 4: Participants activities suspended
    void onSuspendParticipantsActivities() override;
    
    // Method 5: AI Companion status changed
    void onAICompanionActiveChangeNotice(bool bActive) override;
    
    // Method 6: Meeting topic changed
    void onMeetingTopicChanged(const zchar_t* sTopic) override;
    
    // Method 7: Meeting at capacity, provides livestream URL
    void onMeetingFullToWatchLiveStream(const zchar_t* sLiveStreamUrl) override;
    
    // Method 8: User network quality changed
    void onUserNetworkStatusChanged(MeetingComponentType type, ConnectionQuality level, unsigned int userId, bool uplink) override;
    
    // Method 9: WIN32 ONLY - App signal panel updated
#if defined(WIN32)
    void onAppSignalPanelUpdated(IMeetingAppSignalHandler* pHandler) override;
#endif
};
```

**Important notes**:
- Methods 1-8 are cross-platform
- Method 9 is Windows-only but **MUST** be implemented on Windows
- Most apps only care about method 1 (`onMeetingStatusChanged`)

---

## Implementation Patterns

### Minimal Implementation (Empty Stubs)

If you don't need a method's functionality, implement it as an empty stub:

```cpp
void AuthServiceEventListener::onLogout() {
    // We're not using user login, so this never fires
    // Empty implementation is fine
}

void MeetingServiceEventListener::onAICompanionActiveChangeNotice(bool bActive) {
    // We don't care about AI Companion status
    // Empty implementation is fine
}
```
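
If several listeners share the same interface, the empty stubs can live in one adapter base class. A minimal sketch, assuming a hypothetical three-method interface (none of these names are Zoom SDK types):

```cpp
#include <cassert>

// Hypothetical stand-in for an SDK event interface
class IDemoMeetingEvent {
public:
    virtual ~IDemoMeetingEvent() {}
    virtual void onStatusChanged(int status) = 0;
    virtual void onTopicChanged(const char* topic) = 0;
    virtual void onSuspended() = 0;
};

// Hypothetical adapter: every method is an empty stub
class MeetingEventAdapter : public IDemoMeetingEvent {
public:
    void onStatusChanged(int) override {}
    void onTopicChanged(const char*) override {}
    void onSuspended() override {}
};

// Overrides only the callback it needs and inherits the other stubs
class StatusOnlyListener : public MeetingEventAdapter {
public:
    void onStatusChanged(int status) override { lastStatus = status; }
    int lastStatus = -1;
};

void demoAdapter() {
    StatusOnlyListener listener;
    IDemoMeetingEvent& event = listener;  // Call through the interface type
    event.onSuspended();                  // Inherited stub, does nothing
    event.onStatusChanged(3);
    assert(listener.lastStatus == 3);
}
```

When an SDK upgrade adds a pure virtual method, only the adapter needs a new stub.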

### Logging Implementation (Recommended for Debugging)

Add basic logging to see when callbacks fire:

```cpp
void AuthServiceEventListener::onZoomIdentityExpired() {
    std::cout << "[AUTH] Zoom identity expired! Need to regenerate JWT token." << std::endl;
}

void MeetingServiceEventListener::onMeetingStatisticsWarningNotification(StatisticsWarningType type) {
    std::cout << "[MEETING] Statistics warning: " << static_cast<int>(type) << std::endl;
}
```

### Full Implementation (For Important Callbacks)

```cpp
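// onInMeetingCallback and onMeetingEnded are your own callback members, not SDK methods;
// declare them in MeetingServiceEventListener
void MeetingServiceEventListener::onMeetingStatusChanged(MeetingStatus status, int iResult) {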
    switch (status) {
        case MEETING_STATUS_IDLE:
            std::cout << "[MEETING] Status: IDLE" << std::endl;
            break;
        case MEETING_STATUS_CONNECTING:
            std::cout << "[MEETING] Status: CONNECTING" << std::endl;
            break;
        case MEETING_STATUS_INMEETING:
            std::cout << "[MEETING] Status: IN MEETING" << std::endl;
            if (onInMeetingCallback) {
                onInMeetingCallback();  // Trigger custom logic
            }
            break;
        case MEETING_STATUS_ENDED:
            std::cout << "[MEETING] Status: ENDED (Reason: " << iResult << ")" << std::endl;
            if (onMeetingEnded) {
                onMeetingEnded();  // Trigger custom logic
            }
            break;
        case MEETING_STATUS_FAILED:
            std::cout << "[MEETING] Status: FAILED (Error: " << iResult << ")" << std::endl;
            break;
        default:
            std::cout << "[MEETING] Status: UNKNOWN (" << status << ")" << std::endl;
            break;
    }
}
```
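
One way to declare `onInMeetingCallback` and `onMeetingEnded` is as `std::function` members. A minimal sketch, assuming a hypothetical status enum and listener in place of the SDK's `MeetingStatus` and `IMeetingServiceEvent`:

```cpp
#include <cassert>
#include <functional>

// Hypothetical stand-in for the SDK's MeetingStatus enum
enum DemoMeetingStatus { DEMO_CONNECTING, DEMO_INMEETING, DEMO_ENDED };

// Hypothetical listener that forwards status changes to app code
class DemoMeetingListener {
public:
    std::function<void()> onInMeetingCallback;
    std::function<void()> onMeetingEnded;

    void onMeetingStatusChanged(DemoMeetingStatus status) {
        // Check each member first: calling an empty std::function throws
        if (status == DEMO_INMEETING && onInMeetingCallback) {
            onInMeetingCallback();
        } else if (status == DEMO_ENDED && onMeetingEnded) {
            onMeetingEnded();
        }
    }
};

void demoCallbacks() {
    bool joined = false;
    DemoMeetingListener listener;
    listener.onInMeetingCallback = [&joined] { joined = true; };

    listener.onMeetingStatusChanged(DEMO_ENDED);  // No handler set, safely ignored
    listener.onMeetingStatusChanged(DEMO_INMEETING);
    assert(joined);
}
```

Unlike a plain `void (*)()` pointer, `std::function` accepts capturing lambdas, so the handler can update app state directly.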

---

## Complete Header/Source File Template

### Header File (AuthServiceEventListener.h)

```cpp
#pragma once
#include <windows.h>
#include <cstdint>
#include <auth_service_interface.h>
#include <iostream>

using namespace ZOOM_SDK_NAMESPACE;

class AuthServiceEventListener : public IAuthServiceEvent {
public:
    // Constructor with callback
    AuthServiceEventListener(void (*onComplete)());
    
    // All 6 required methods
    void onAuthenticationReturn(AuthResult ret) override;
    void onLoginReturnWithReason(LOGINSTATUS ret, IAccountInfo* info, LoginFailReason reason) override;
    void onLogout() override;
    void onZoomIdentityExpired() override;
    void onZoomAuthIdentityExpired() override;
#if defined(WIN32)
    void onNotificationServiceStatus(SDKNotificationServiceStatus status, SDKNotificationServiceError error) override;
#endif

private:
    void (*onAuthComplete)();
};
```

### Source File (AuthServiceEventListener.cpp)

```cpp
#include "AuthServiceEventListener.h"

AuthServiceEventListener::AuthServiceEventListener(void (*onComplete)())
    : onAuthComplete(onComplete) {}

void AuthServiceEventListener::onAuthenticationReturn(AuthResult ret) {
    if (ret == AUTHRET_SUCCESS) {
        std::cout << "[AUTH] Authentication successful!" << std::endl;
        if (onAuthComplete) {
            onAuthComplete();
        }
    } else {
        std::cout << "[AUTH] Authentication failed: " << ret << std::endl;
    }
}

void AuthServiceEventListener::onLoginReturnWithReason(LOGINSTATUS ret, IAccountInfo* info, LoginFailReason reason) {
    std::cout << "[AUTH] Login return (not used for JWT): " << ret << std::endl;
}

void AuthServiceEventListener::onLogout() {
    std::cout << "[AUTH] Logout" << std::endl;
}

void AuthServiceEventListener::onZoomIdentityExpired() {
    std::cout << "[AUTH] Zoom identity expired!" << std::endl;
}

void AuthServiceEventListener::onZoomAuthIdentityExpired() {
    std::cout << "[AUTH] Zoom auth identity expiring soon!" << std::endl;
}

#if defined(WIN32)
void AuthServiceEventListener::onNotificationServiceStatus(SDKNotificationServiceStatus status, SDKNotificationServiceError error) {
    std::cout << "[AUTH] Notification service status: " << status << ", error: " << error << std::endl;
}
#endif
```

---

## Troubleshooting

### Error: "Cannot instantiate abstract class"

**Cause**: You're missing one or more pure virtual method implementations.

**Solution**:
1. Read the compiler error carefully - it lists the missing methods
2. Look up the method signature in the SDK header file
3. Add the method to both your .h and .cpp files
4. Use the `override` keyword to catch signature mismatches

**Example error**:
```
error C2259: 'AuthServiceEventListener': cannot instantiate abstract class
note: due to following members:
'void IAuthServiceEvent::onNotificationServiceStatus(...)': is abstract
```

**Fix**: Add the missing method:
```cpp
// In .h file
#if defined(WIN32)
void onNotificationServiceStatus(SDKNotificationServiceStatus status, SDKNotificationServiceError error) override;
#endif

// In .cpp file
#if defined(WIN32)
void AuthServiceEventListener::onNotificationServiceStatus(SDKNotificationServiceStatus status, SDKNotificationServiceError error) {
    // Empty implementation is fine if you don't need this
}
#endif
```

### Error: "No suitable user-defined conversion"

**Cause**: Method signature doesn't match exactly (wrong parameter types, missing const, etc.).

**Solution**: Copy the signature EXACTLY from the SDK header file, including:
- `const` qualifiers
- Pointer vs reference (`*` vs `&`)
- Parameter order
- Return type
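
A single dropped `const` is enough to break the override. A minimal sketch, assuming a hypothetical interface modeled on `onMeetingParameterNotification` (all names below are stand-ins):

```cpp
#include <type_traits>

// Hypothetical stand-ins for an SDK struct and interface
struct DemoParameter { int meetingType; };

class IDemoParamEvent {
public:
    virtual ~IDemoParamEvent() {}
    virtual void onParameter(const DemoParameter* param) = 0;
};

// Missing const: this declares a NEW method that hides the base one.
// Adding `override` here would turn the mismatch into a compile error on this line.
class MismatchedListener : public IDemoParamEvent {
public:
    void onParameter(DemoParameter*) {}
};

// Signature copied exactly, so it overrides the pure virtual method
class MatchedListener : public IDemoParamEvent {
public:
    void onParameter(const DemoParameter*) override {}
};

static_assert(std::is_abstract<MismatchedListener>::value, "base method was not overridden");
static_assert(!std::is_abstract<MatchedListener>::value, "base method was overridden");
```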

### WIN32 Methods Not Compiling

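**Cause**: The `#if defined(WIN32)` wrapper is missing, so your declaration is compiled even when the SDK header leaves the method out. Note that MSVC predefines `_WIN32`, not `WIN32`.

**Solution**: Wrap WIN32-only methods in both .h and .cpp files, and make sure `WIN32` is defined the same way for the SDK headers and your own files: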
```cpp
#if defined(WIN32)
// "..." is a placeholder: copy the full parameter list from the SDK header
void onNotificationServiceStatus(...) override;
#endif
```
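
A preprocessor guard can flag a Windows build where `WIN32` was never defined. A minimal sketch, assuming a hypothetical interface that uses the same `#if defined(WIN32)` pattern (the guard is a suggestion, not an SDK requirement):

```cpp
#include <type_traits>

// Suggested guard: _WIN32 comes from the compiler, WIN32 from project settings or headers
#if defined(_WIN32) && !defined(WIN32)
#error "Define WIN32 before including the SDK headers"
#endif

// Hypothetical stand-in for an SDK interface with a Windows-only method
class IDemoPlatformEvent {
public:
    virtual ~IDemoPlatformEvent() {}
    virtual void onCommon() = 0;
#if defined(WIN32)
    virtual void onWindowsOnly(int status) = 0;
#endif
};

// Uses the same condition as the interface, so both sides always agree
class PlatformListener : public IDemoPlatformEvent {
public:
    void onCommon() override {}
#if defined(WIN32)
    void onWindowsOnly(int) override {}
#endif
};

static_assert(!std::is_abstract<PlatformListener>::value, "listener is complete on this platform");
```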

---

## Custom UI Interfaces

These interfaces are required when using Custom UI mode (`ENABLE_CUSTOMIZED_UI_FLAG`).

### ICustomizedUIMgrEvent (3 methods required)

**File**: `SDK/x64/h/customized_ui/customized_ui_mgr.h`

```cpp
class CustomUIMgrEventListener : public ICustomizedUIMgrEvent {
public:
    // Method 1: Video container destroyed by SDK (e.g., meeting ended)
    void onVideoContainerDestroyed(ICustomizedVideoContainer* pContainer) override;
    
    // Method 2: Share render destroyed by SDK
    void onShareRenderDestroyed(ICustomizedShareRender* pRender) override;
    
    // Method 3: Immersive container destroyed by SDK
    void onImmersiveContainerDestroyed() override;
};
```

**Important notes**:
- These fire when the SDK destroys containers on its own (e.g., meeting ends)
- You MUST null out your pointers in these callbacks to avoid dangling references
- All 3 are always required
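
Nulling out the cached pointers might look like this minimal sketch. The `Demo*` structs are hypothetical stand-ins for the SDK's container and render types, and keeping one pointer of each kind is an assumption:

```cpp
#include <cassert>

// Hypothetical stand-ins for SDK-owned objects
struct DemoVideoContainer {};
struct DemoShareRender {};
struct DemoImmersiveContainer {};

// Hypothetical listener holding non-owning pointers (assumes one of each)
class DemoCustomUIListener {
public:
    DemoVideoContainer* videoContainer = nullptr;
    DemoShareRender* shareRender = nullptr;
    DemoImmersiveContainer* immersiveContainer = nullptr;

    void onVideoContainerDestroyed(DemoVideoContainer* pContainer) {
        // Compare first so an unrelated container doesn't clear our pointer
        if (videoContainer == pContainer) videoContainer = nullptr;
    }

    void onShareRenderDestroyed(DemoShareRender* pRender) {
        if (shareRender == pRender) shareRender = nullptr;
    }

    void onImmersiveContainerDestroyed() {
        // No argument to compare against, so clear unconditionally
        immersiveContainer = nullptr;
    }
};

void demoDestroyed() {
    DemoVideoContainer container;
    DemoCustomUIListener listener;
    listener.videoContainer = &container;
    listener.onVideoContainerDestroyed(&container);
    assert(listener.videoContainer == nullptr);
}
```

The callbacks only clear pointers and never `delete` them, since the SDK is the side destroying these objects.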

---

### ICustomizedVideoContainerEvent (6 methods required)

**File**: `SDK/x64/h/customized_ui/customized_video_container.h`

```cpp
class VideoContainerEventListener : public ICustomizedVideoContainerEvent {
public:
    // Method 1: User changed for a video render element
    void onRenderUserChanged(IVideoRenderElement* pElement, unsigned int userid) override;
    
    // Method 2: Data type changed (video, avatar, screen name)
    void onRenderDataTypeChanged(IVideoRenderElement* pElement, VideoRenderDataType dataType) override;
    
    // Method 3: Layout notification (container resized, recompute element positions)
    void onLayoutNotification(RECT wnd_client_rect) override;
    
    // Method 4: A video render element was destroyed
    void onVideoRenderElementDestroyed(IVideoRenderElement* pElement) override;
    
    // Method 5: Window messages from SDK child HWND (mouse, keyboard)
    void onWindowMsgNotification(UINT uMsg, WPARAM wParam, LPARAM lParam) override;
    
    // Method 6: Video subscription failed for an element
    void onSubscribeUserFail(ZoomSDKVideoSubscribeFailReason fail_reason, IVideoRenderElement* pElement) override;
};
```

**Important notes**:
- `onLayoutNotification` is where you re-layout video elements after container resize
- `onWindowMsgNotification` forwards input from SDK's child HWND (see [Custom UI Architecture](../concepts/custom-ui-architecture.md))
- `VideoRenderDataType` values: `VideoRenderData_Video`, `VideoRenderData_Avatar`, `VideoRenderData_ScreenName`
- `ZoomSDKVideoSubscribeFailReason` values: `ViewOnly`, `NotInMeeting`, `HasSubscribe1080POr720`, `HasSubscribeTwo720P`, `HasSubscribeExceededLimit`, `TooFrequentCall`
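
Inside `onLayoutNotification` you need one rectangle per video element. A minimal sketch of a near-square grid, assuming a hypothetical `computeGrid` helper and a `DemoRect` struct that mirrors the Win32 `RECT` fields (the grid layout is one possible choice, not something the SDK prescribes):

```cpp
#include <cassert>
#include <vector>

// Hypothetical stand-in for the Win32 RECT
struct DemoRect { long left, top, right, bottom; };

// Hypothetical helper: split the client area into `count` cells, row by row
std::vector<DemoRect> computeGrid(const DemoRect& client, long count) {
    std::vector<DemoRect> cells;
    if (count <= 0) return cells;

    long cols = 1;
    while (cols * cols < count) ++cols;           // Smallest square that fits count
    const long rows = (count + cols - 1) / cols;  // Round up

    const long width = client.right - client.left;
    const long height = client.bottom - client.top;

    for (long i = 0; i < count; ++i) {
        const long col = i % cols;
        const long row = i / cols;
        // Multiply before dividing so adjacent cells share edges without gaps
        cells.push_back({client.left + width * col / cols,
                         client.top + height * row / rows,
                         client.left + width * (col + 1) / cols,
                         client.top + height * (row + 1) / rows});
    }
    return cells;
}

void demoGrid() {
    // 3 elements in 800x600 use a 2x2 grid; the third starts the second row
    const std::vector<DemoRect> cells = computeGrid({0, 0, 800, 600}, 3);
    assert(cells[2].left == 0 && cells[2].top == 300);
}
```

Pass `wnd_client_rect` and your element count to the helper, then apply each cell to the matching video element.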

---

### ICustomizedShareRenderEvent (3 methods required)

**File**: `SDK/x64/h/customized_ui/customized_share_render.h`

```cpp
class ShareRenderEventListener : public ICustomizedShareRenderEvent {
public:
    // Method 1: Started receiving shared content
    void onSharingContentStartReceiving() override;
    
    // Method 2: Share source changed or sharing closed
    void onSharingSourceNotification(unsigned int nShareSourceID) override;
    
    // Method 3: Window messages from share render's child HWND
    void onWindowMsgNotification(UINT uMsg, WPARAM wParam, LPARAM lParam) override;
};
```

**Important notes**:
- When `onSharingSourceNotification` fires with a new ID, call `SetShareSourceID(nShareSourceID)` and then `Show()` on the share render
- When sharing stops, `nShareSourceID` is 0, so call `Hide()` on the share render
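
The two notes above can be sketched as follows. `DemoShareRender` is a hypothetical mock of `ICustomizedShareRender`; the method names come from the notes, while the `void` return types and the state fields are assumptions:

```cpp
#include <cassert>

// Hypothetical mock: return types and fields are assumptions, not the SDK's definitions
struct DemoShareRender {
    unsigned int sourceID = 0;
    bool visible = false;

    void SetShareSourceID(unsigned int id) { sourceID = id; }
    void Show() { visible = true; }
    void Hide() { visible = false; }
};

// Hypothetical listener holding a non-owning pointer to the render
class DemoShareListener {
public:
    DemoShareRender* render = nullptr;

    void onSharingSourceNotification(unsigned int nShareSourceID) {
        if (!render) return;  // The render may already have been destroyed
        if (nShareSourceID == 0) {
            render->Hide();   // Sharing stopped
            return;
        }
        render->SetShareSourceID(nShareSourceID);
        render->Show();
    }
};

void demoShare() {
    DemoShareRender render;
    DemoShareListener listener;
    listener.render = &render;
    listener.onSharingSourceNotification(42);
    assert(render.visible && render.sourceID == 42);
}
```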

---

### Quick Reference: Custom UI Method Counts

| Interface | Methods | File |
|-----------|---------|------|
| `ICustomizedUIMgrEvent` | 3 | `customized_ui/customized_ui_mgr.h` |
| `ICustomizedVideoContainerEvent` | 6 | `customized_ui/customized_video_container.h` |
| `ICustomizedShareRenderEvent` | 3 | `customized_ui/customized_share_render.h` |
| `ICustomizedImmersiveContainerEvent` | 1 | `customized_ui/customized_immersive_container.h` |
| **Total Custom UI methods** | **13** | |

---

## SDK Version Differences

Different SDK versions may have different required methods. This guide is for **SDK v6.7.2.26830**.

If you're using a different version:
1. Run `grep "= 0" SDK/x64/h/auth_service_interface.h` to see your version's methods
2. Run `grep "= 0" SDK/x64/h/meeting_service_interface.h` 
3. Compare against this guide to identify new or removed methods
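
If you still have the previous SDK on disk, the comparison can be automated. A minimal sketch with two hypothetical helpers, assuming each declaration fits on one line:

```bash
# Hypothetical helper: sorted pure virtual declarations, without indentation or CR characters
list_pure_virtuals() {
    tr -d '\r' < "$1" |
        sed -nE '/virtual.*=[[:space:]]*0[[:space:]]*;/{s/^[[:space:]]+//;p;}' |
        sort
}

# Hypothetical helper: show declarations removed or added between two headers
# Usage: diff_pure_virtuals <old_header> <new_header>
diff_pure_virtuals() (
    old=$(mktemp)
    new=$(mktemp)
    list_pure_virtuals "$1" > "$old"
    list_pure_virtuals "$2" > "$new"
    comm -23 "$old" "$new" | sed 's/^/removed: /'  # Only in the old header
    comm -13 "$old" "$new" | sed 's/^/added: /'    # Only in the new header
    rm -f "$old" "$new"
)
```

A method whose signature changed appears once as `removed` and once as `added`.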

---

## Quick Reference Commands

```bash
# List all pure virtual methods in SDK
grep "= 0" SDK/x64/h/*.h

# Count methods per interface
grep -c "= 0" SDK/x64/h/auth_service_interface.h      # Should be 6
grep -c "= 0" SDK/x64/h/meeting_service_interface.h   # Should be 9

# Find method signature
grep -A 5 "onAuthenticationReturn" SDK/x64/h/auth_service_interface.h

# Verify your implementation has all methods
grep "override" src/AuthServiceEventListener.h        # Should match SDK count
```

---

## Related Documentation

- [Build Errors Guide](../troubleshooting/build-errors.md) - Header dependency issues
- [Authentication Pattern](../examples/authentication-pattern.md) - Using IAuthServiceEvent
- [Windows Reference](windows-reference.md) - General SDK setup

---

**Last Updated**: Based on Zoom Windows Meeting SDK v6.7.2.26830
