# Meeting SDK - Windows Reference

Reference for the Zoom Meeting SDK on Windows, covering dependencies, Visual Studio setup, the core API, and troubleshooting.

## System Requirements

- **OS**: Windows 10 or later, Windows Server 2016+
- **Architecture**: x86 (32-bit) and x64 (64-bit)
- **IDE**: Visual Studio 2019, 2022, or later
- **C++ Standard**: C++11 or later

## Dependencies

### Required Tools

```powershell
# Install vcpkg (package manager for C++)
git clone https://github.com/Microsoft/vcpkg.git C:\vcpkg
cd C:\vcpkg
.\bootstrap-vcpkg.bat
.\vcpkg integrate install
```

### Required Libraries

```powershell
# For x64
.\vcpkg install jsoncpp:x64-windows
.\vcpkg install curl:x64-windows

# For x86
.\vcpkg install jsoncpp:x86-windows
.\vcpkg install curl:x86-windows

# Set the default triplet for the current PowerShell session (optional)
$env:VCPKG_DEFAULT_TRIPLET = "x64-windows"
```

### Visual Studio Workloads

Select the following workload and components in the Visual Studio Installer:
- Desktop development with C++
- Windows 10/11 SDK
- C++ CMake tools (optional, for CMake projects)

## Visual Studio Project Configuration

### Project Properties Template

Create a new C++ Console Application, then configure:

#### C/C++ Settings

**General → Additional Include Directories:**
```
$(SolutionDir)SDK\$(PlatformTarget)\h
$(SolutionDir)SDK\$(PlatformTarget)\h\meeting_service_components
$(SolutionDir)SDK\$(PlatformTarget)\h\rawdata
C:\vcpkg\packages\jsoncpp_$(PlatformTarget)-windows\include
C:\vcpkg\packages\curl_$(PlatformTarget)-windows\include
```

**Preprocessor → Preprocessor Definitions** (include `_DEBUG` in the Debug configuration only):
```
WIN32
_DEBUG
_CONSOLE
_UNICODE
UNICODE
%(PreprocessorDefinitions)
```

**Code Generation → Runtime Library:**
- Debug: Multi-threaded Debug DLL (/MDd)
- Release: Multi-threaded DLL (/MD)

#### Linker Settings

**General → Additional Library Directories:**
```
$(SolutionDir)SDK\$(PlatformTarget)\lib
C:\vcpkg\packages\jsoncpp_$(PlatformTarget)-windows\lib
C:\vcpkg\packages\curl_$(PlatformTarget)-windows\lib
```

**Input → Additional Dependencies:**
```
sdk.lib
ws2_32.lib
%(AdditionalDependencies)
```

#### Build Events

**Post-Build Event → Command Line:**
```cmd
xcopy /Y /D "$(SolutionDir)SDK\$(PlatformTarget)\bin\*.*" "$(OutDir)"
xcopy /Y /D "$(ProjectDir)config.json" "$(OutDir)"
```

This copies all SDK DLLs and config.json to your output directory.

### CMakeLists.txt Template (Alternative)

```cmake
cmake_minimum_required(VERSION 3.16)

project(ZoomMeetingSDK CXX)
set(CMAKE_CXX_STANDARD 11)
set(CMAKE_CXX_STANDARD_REQUIRED ON)

# Set output directories
set(CMAKE_ARCHIVE_OUTPUT_DIRECTORY ${CMAKE_SOURCE_DIR}/lib)
set(CMAKE_LIBRARY_OUTPUT_DIRECTORY ${CMAKE_SOURCE_DIR}/lib)
set(CMAKE_RUNTIME_OUTPUT_DIRECTORY ${CMAKE_SOURCE_DIR}/bin)

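# Find vcpkg packages. Configure with
# -DCMAKE_TOOLCHAIN_FILE=C:/vcpkg/scripts/buildsystems/vcpkg.cmake so these resolve.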
find_package(jsoncpp CONFIG REQUIRED)
find_package(CURL REQUIRED)

# Include directories
include_directories(
    ${CMAKE_SOURCE_DIR}/SDK/x64/h
    ${CMAKE_SOURCE_DIR}/SDK/x64/h/meeting_service_components
    ${CMAKE_SOURCE_DIR}/SDK/x64/h/rawdata
)

# Link directories
link_directories(
    ${CMAKE_SOURCE_DIR}/SDK/x64/lib
    ${CMAKE_SOURCE_DIR}/SDK/x64/bin
)

# Source files
add_executable(YourApp
    YourApp.cpp
    AuthServiceEventListener.cpp
    MeetingServiceEventListener.cpp
    NetworkConnectionHandler.cpp
    WebService.cpp
    # Add more source files as needed
)

# Link libraries
target_link_libraries(YourApp
    sdk.lib
    JsonCpp::JsonCpp
    CURL::libcurl
)

# Copy DLLs to output directory
add_custom_command(TARGET YourApp POST_BUILD
    COMMAND ${CMAKE_COMMAND} -E copy_directory
    "${CMAKE_SOURCE_DIR}/SDK/x64/bin"
    $<TARGET_FILE_DIR:YourApp>
)

# Copy config.json
configure_file(
    ${CMAKE_SOURCE_DIR}/config.json
    ${CMAKE_SOURCE_DIR}/bin/config.json
    COPYONLY
)
```

## Configuration File

### config.json Format

```json
{
  "sdk_jwt": "eyJhbGciOiJIUzI1NiIsInR5cCI6IkpXVCJ9...",
  "meeting_number": "1234567890",
  "passcode": "abc123",
  "video_source": "Big_Buck_Bunny_720_10s_1MB.mp4",
  "zak": ""
}
```

### Reading Config in Code

```cpp
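#include <fstream>
#include <iostream>
#include <string>
#include <json/json.h>

// Assumed globals, read later when building the auth and join parameters
std::wstring sdk_jwt;
unsigned long long meeting_number = 0;  // same type as UINT64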

void LoadConfig() {
    std::ifstream f("config.json");
    Json::Value config;
    
    if (f.is_open()) {
        try {
            f >> config;
            
            // Extract values
            std::string jwt = config["sdk_jwt"].asString();
            std::string meetingNum = config["meeting_number"].asString();
            std::string passcode = config["passcode"].asString();
            
            // Convert to wstring for the SDK (byte-wise widening is only valid for ASCII, such as a JWT)
            sdk_jwt = std::wstring(jwt.begin(), jwt.end());
            meeting_number = std::stoull(meetingNum);
            // ...
        } catch (const std::exception& e) {
            std::cerr << "Error parsing config.json: " << e.what() << std::endl;
        }
    } else {
        std::cerr << "config.json not found" << std::endl;
    }
}
```
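
The iterator-range conversion in `LoadConfig()` widens one byte at a time, so it garbles non-ASCII values such as an accented display name. A minimal sketch of a UTF-8 aware conversion, assuming `config.json` is saved as UTF-8; `Utf8ToWide` is a hypothetical helper, not part of the SDK:

```cpp
#include <codecvt>
#include <locale>
#include <string>

// Hypothetical helper: decodes UTF-8 text into UTF-16 code units.
// Assumes the input is UTF-8; throws std::range_error on invalid sequences.
std::wstring Utf8ToWide(const std::string& utf8) {
    std::wstring_convert<std::codecvt_utf8_utf16<wchar_t>> converter;
    return converter.from_bytes(utf8);
}
```

`std::wstring_convert` is available from C++11 but deprecated in C++17; on newer language standards, the Win32 function `MultiByteToWideChar` with `CP_UTF8` does the same job.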

## Event Listeners

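### Complete Event Listener Templates

The listener interfaces are abstract classes, so each listener must override every pure virtual method declared in the headers of your SDK version. Compare these templates against those headers and add or remove methods to match.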

#### AuthServiceEventListener.cpp

```cpp
#include "AuthServiceEventListener.h"
#include <iostream>

AuthServiceEventListener::AuthServiceEventListener(void (*onComplete)()) 
    : onAuthComplete(onComplete) {}

void AuthServiceEventListener::onAuthenticationReturn(AuthResult ret) {
    switch (ret) {
    case AUTHRET_SUCCESS:
        std::cout << "Authentication successful" << std::endl;
        if (onAuthComplete) onAuthComplete();
        break;
    case AUTHRET_KEYORSECRETEMPTY:
        std::cerr << "SDK Key or Secret is empty" << std::endl;
        break;
    case AUTHRET_JWTTOKENWRONG:
        std::cerr << "JWT token is invalid" << std::endl;
        break;
    case AUTHRET_OVERTIME:
        std::cerr << "Authentication timeout" << std::endl;
        break;
    default:
        std::cerr << "Authentication failed: " << ret << std::endl;
    }
}

void AuthServiceEventListener::onLoginReturnWithReason(
    LOGINSTATUS ret, 
    IAccountInfo* info, 
    LoginFailReason reason) {
    // Handle login status
}

void AuthServiceEventListener::onLogout() {
    std::cout << "Logged out" << std::endl;
}

void AuthServiceEventListener::onZoomIdentityExpired() {
    std::cout << "Zoom identity expired" << std::endl;
}

void AuthServiceEventListener::onZoomAuthIdentityExpired() {
    std::cout << "Zoom auth identity expired - need to re-authenticate" << std::endl;
}
```

#### MeetingServiceEventListener.cpp

```cpp
#include "MeetingServiceEventListener.h"
#include <iostream>

MeetingServiceEventListener::MeetingServiceEventListener(
    void (*onJoined)(),
    void (*onEnded)(), 
    void (*onInMeeting)()
) : onMeetingJoined(onJoined), 
    onMeetingEnded(onEnded),
    onInMeetingCallback(onInMeeting) {}

void MeetingServiceEventListener::onMeetingStatusChanged(
    MeetingStatus status, 
    int iResult) {
    
    switch (status) {
    case MEETING_STATUS_IDLE:
        std::cout << "Meeting status: IDLE" << std::endl;
        break;
    case MEETING_STATUS_CONNECTING:
        std::cout << "Meeting status: CONNECTING" << std::endl;
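        // The join is still in progress here; wait for MEETING_STATUS_INMEETING
        // before starting recording or subscribing to raw data
        if (onMeetingJoined) onMeetingJoined();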
        break;
    case MEETING_STATUS_WAITINGFORHOST:
        std::cout << "Meeting status: WAITING FOR HOST" << std::endl;
        break;
    case MEETING_STATUS_INMEETING:
        std::cout << "Meeting status: IN MEETING" << std::endl;
        if (onInMeetingCallback) onInMeetingCallback();
        break;
    case MEETING_STATUS_DISCONNECTING:
        std::cout << "Meeting status: DISCONNECTING" << std::endl;
        break;
    case MEETING_STATUS_RECONNECTING:
        std::cout << "Meeting status: RECONNECTING" << std::endl;
        break;
    case MEETING_STATUS_FAILED:
        std::cerr << "Meeting status: FAILED (code: " << iResult << ")" << std::endl;
        if (onMeetingEnded) onMeetingEnded();
        break;
    case MEETING_STATUS_ENDED:
        std::cout << "Meeting status: ENDED" << std::endl;
        if (onMeetingEnded) onMeetingEnded();
        break;
    default:
        std::cout << "Meeting status: UNKNOWN (" << status << ")" << std::endl;
    }
}

void MeetingServiceEventListener::onMeetingStatisticsWarningNotification(
    StatisticsWarningType type) {
    std::cout << "Meeting statistics warning: " << type << std::endl;
}

void MeetingServiceEventListener::onMeetingParameterNotification(
    const MeetingParameter* param) {
    if (param) {
        std::cout << "Meeting parameter notification" << std::endl;
    }
}

void MeetingServiceEventListener::onSuspendParticipantsActivities() {
    std::cout << "Participants activities suspended" << std::endl;
}

void MeetingServiceEventListener::onAICompanionActiveChangeNotice(bool isActive) {
    std::cout << "AI Companion " << (isActive ? "activated" : "deactivated") << std::endl;
}
```
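
The constructor takes plain function pointers, which cannot capture local state. One way to report status back to the rest of the app is through shared flags. In this sketch the flag and function names are hypothetical, and `std::atomic` is used on the assumption that another thread may read the flags:

```cpp
#include <atomic>

// Hypothetical shared state, written by the callbacks and read by the main loop
std::atomic<bool> g_inMeeting(false);
std::atomic<bool> g_exitRequested(false);

// Passed as onJoined: runs on CONNECTING, so there is nothing to enable yet
void HandleJoined() {}

// Passed as onEnded: runs on both FAILED and ENDED
void HandleEnded() {
    g_inMeeting = false;
    g_exitRequested = true;
}

// Passed as onInMeeting: runs on INMEETING
void HandleInMeeting() {
    g_inMeeting = true;
}
```

The argument order follows the constructor, `MeetingServiceEventListener(&HandleJoined, &HandleEnded, &HandleInMeeting)`, and the listener is then registered with `IMeetingService::SetEvent()`.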

#### MeetingRecordingCtrlEventListener.cpp

```cpp
#include "MeetingRecordingCtrlEventListener.h"
#include <iostream>

void MeetingRecordingCtrlEventListener::onRecordingStatus(RecordingStatus status) {
    switch (status) {
    case Recording_Start:
        std::cout << "Recording started" << std::endl;
        break;
    case Recording_Stop:
        std::cout << "Recording stopped" << std::endl;
        break;
    case Recording_DiskFull:
        std::cerr << "Recording stopped - disk full" << std::endl;
        break;
    case Recording_Pause:
        std::cout << "Recording paused" << std::endl;
        break;
    case Recording_Connecting:
        std::cout << "Recording connecting" << std::endl;
        break;
    default:
        std::cout << "Recording status: " << status << std::endl;
    }
}

void MeetingRecordingCtrlEventListener::onRecordPrivilegeChanged(bool bCanRec) {
    std::cout << "Recording privilege: " << (bCanRec ? "granted" : "revoked") << std::endl;
}

void MeetingRecordingCtrlEventListener::onCloudRecordingStatus(RecordingStatus status) {
    std::cout << "Cloud recording status: " << status << std::endl;
}

void MeetingRecordingCtrlEventListener::onRecordingPrivilegeRequestStatus(
    RequestRecPrivilegeStatus status) {
    std::cout << "Recording privilege request status: " << status << std::endl;
}

void MeetingRecordingCtrlEventListener::onLocalRecordingPrivilegeRequestStatus(
    RequestLocalRecordingStatus status) {
    std::cout << "Local recording privilege request status: " << status << std::endl;
}

void MeetingRecordingCtrlEventListener::onLocalRecordingPrivilegeResponse(
    bool bAccept) {
    std::cout << "Local recording privilege " 
              << (bAccept ? "accepted" : "denied") << std::endl;
}

void MeetingRecordingCtrlEventListener::onCustomizedLocalRecordingSourceNotification(
    ICustomizedLocalRecordingLayoutHelper* layout_helper) {
    std::cout << "Customized local recording source notification" << std::endl;
}
```

## Raw Data Requirements

### Recording Permission

Raw data access requires one of the following:
1. **Host** status
2. **Co-host** status
3. **Recording permission** granted by the host
4. **Recording token** (passed as `app_privilege_token` when joining)

```cpp
#include <iostream>

// Assumes meetingService is a valid IMeetingService* defined elsewhere
bool CheckAndStartRawRecording() {
    IMeetingRecordingController* recordCtrl = 
        meetingService->GetMeetingRecordingController();
    
    if (!recordCtrl) {
        std::cerr << "Failed to get recording controller" << std::endl;
        return false;
    }
    
    // false: check local recording rather than cloud recording
    SDKError canStart = recordCtrl->CanStartRecording(false, 0);
    
    if (canStart == SDKERR_SUCCESS) {
        SDKError err = recordCtrl->StartRawRecording();
        if (err == SDKERR_SUCCESS) {
            std::cout << "Raw recording started" << std::endl;
            return true;
        } else {
            std::cerr << "StartRawRecording failed: " << err << std::endl;
            return false;
        }
    } else {
        std::cout << "Need host/cohost/recording permission" << std::endl;
        std::cout << "Requesting recording privilege..." << std::endl;
        recordCtrl->RequestLocalRecordingPrivilege();
        return false;
    }
}
```
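
`CheckAndStartRawRecording()` returns `false` after requesting the privilege, so something has to call it again once the host responds. A minimal sketch of that retry, driven from the in-meeting callback and from `onRecordPrivilegeChanged()`. `RawRecordingStarter` is a hypothetical class:

```cpp
#include <functional>
#include <utility>

// Hypothetical helper: retries the start function until it succeeds once
class RawRecordingStarter {
public:
    // tryStart returns true when raw recording started
    explicit RawRecordingStarter(std::function<bool()> tryStart)
        : tryStart_(std::move(tryStart)) {}

    // First attempt, made when the meeting reaches INMEETING
    void OnInMeeting() { Attempt(); }

    // Forwarded from onRecordPrivilegeChanged(bCanRec)
    void OnPrivilegeChanged(bool canRecord) {
        if (canRecord) {
            Attempt();
        }
    }

    bool started() const { return started_; }

private:
    // Skips the call if recording has already been started
    void Attempt() {
        if (!started_) started_ = tryStart_();
    }

    std::function<bool()> tryStart_;
    bool started_ = false;
};
```

Constructing it as `RawRecordingStarter starter(CheckAndStartRawRecording);` keeps the SDK calls in one function, and the `started_` flag prevents a second `StartRawRecording()` call on repeated notifications.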

### Video Resolutions

```cpp
// Available resolutions (call only the one you need)
videoHelper->setRawDataResolution(ZoomSDKResolution_90P);    // 160x90
videoHelper->setRawDataResolution(ZoomSDKResolution_180P);   // 320x180
videoHelper->setRawDataResolution(ZoomSDKResolution_360P);   // 640x360
videoHelper->setRawDataResolution(ZoomSDKResolution_720P);   // 1280x720
videoHelper->setRawDataResolution(ZoomSDKResolution_1080P);  // 1920x1080
```

### Audio Format

- **Format**: PCM (raw, uncompressed)
- **Sample Rate**: 32000 Hz (typical)
- **Channels**: Mono (1) or Stereo (2)
- **Bit Depth**: 16-bit
- **Byte Order**: Little-endian
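
These values determine the data rate: sample rate × channels × 2 bytes per second. A small sketch with hypothetical helper names, assuming 16-bit samples and a non-zero sample rate and channel count:

```cpp
#include <cstdint>

const std::uint32_t kBytesPerSample = 2;  // 16-bit PCM

// Hypothetical helper: bytes produced per second of audio
std::uint32_t PcmBytesPerSecond(std::uint32_t sampleRate, std::uint32_t channels) {
    return sampleRate * channels * kBytesPerSample;
}

// Hypothetical helper: playback length of a buffer in milliseconds
double PcmDurationMs(std::uint64_t byteCount, std::uint32_t sampleRate,
                     std::uint32_t channels) {
    return byteCount * 1000.0 / PcmBytesPerSecond(sampleRate, channels);
}
```

At 32000 Hz mono this gives 64000 bytes per second, so a 640-byte buffer holds 10 ms of audio.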

## API Reference

### InitParam Structure

```cpp
struct tagInitParam {
    const wchar_t* strWebDomain;        // "https://zoom.us"
    const wchar_t* strSupportUrl;       // Support URL
    SDK_LANGUAGE_ID emLanguageID;       // LANGUAGE_English, etc.
    bool enableGenerateDump;            // Enable crash dump
    bool enableLogByDefault;            // Enable logging
    unsigned int uiLogFileSize;         // Log file size (MB, default: 5)
    const wchar_t* strLogFileFolder;    // Custom log folder path
    RawDataOptions rawdataOpts;         // Raw data options
    ConfigurableOptions obConfigOpts;   // Config options
};
```

### IAuthService Methods

| Method | Description | Returns |
|--------|-------------|---------|
| `SetEvent(IAuthServiceEvent*)` | Set auth callback | `SDKError` |
| `SDKAuth(AuthContext&)` | Authenticate with JWT | `SDKError` |
| `GetAuthResult()` | Get auth status | `AuthResult` |
| `LogOut()` | Logout | `SDKError` |
| `GetAccountInfo()` | Get account info | `IAccountInfo*` |

### IMeetingService Methods

| Method | Description | Returns |
|--------|-------------|---------|
| `SetEvent(IMeetingServiceEvent*)` | Set meeting callback | `SDKError` |
| `Join(JoinParam&)` | Join meeting | `SDKError` |
| `Start(StartParam&)` | Start meeting | `SDKError` |
| `Leave(LeaveMeetingCmd)` | Leave meeting | `SDKError` |
| `GetMeetingStatus()` | Get status | `MeetingStatus` |
| `GetMeetingInfo()` | Get meeting info | `IMeetingInfo*` |
| `GetMeetingVideoController()` | Video control | `IMeetingVideoController*` |
| `GetMeetingAudioController()` | Audio control | `IMeetingAudioController*` |
| `GetMeetingRecordingController()` | Recording control | `IMeetingRecordingController*` |
| `GetMeetingParticipantsController()` | Participants | `IMeetingParticipantsController*` |
| `GetMeetingChatController()` | Chat control | `IMeetingChatController*` |

### JoinParam4WithoutLogin Structure

```cpp
// Summary only: check meeting_service_interface.h in your SDK version for the exact fields
struct JoinParam4WithoutLogin {
    UINT64 meetingNumber;               // Meeting number
    const wchar_t* userName;            // Display name
    const wchar_t* psw;                 // Meeting password
    const wchar_t* vanityID;            // Personal link name
    const wchar_t* customer_key;        // Customer key
    const wchar_t* webinarToken;        // Webinar token
    const wchar_t* userZAK;             // Zoom Access Key
    const wchar_t* app_privilege_token; // App privilege token (for raw data)
    const wchar_t* onBehalfToken;       // On behalf token
    bool isVideoOff;                    // Start with video off
    bool isAudioOff;                    // Start with audio off
    bool isDirectShareDesktop;          // Share desktop directly
    bool isAudioAutoConnect;            // Auto-connect to audio
    bool isAutoRecording;               // Auto-start recording
};
```

### IZoomSDKRenderer Methods

| Method | Description | Returns |
|--------|-------------|---------|
| `setRawDataResolution(ZoomSDKResolution)` | Set resolution | `SDKError` |
| `subscribe(uint32_t userId, ZoomSDKRawDataType)` | Subscribe to video | `SDKError` |
| `unSubscribe()` | Unsubscribe | `SDKError` |
| `getResolution()` | Get resolution | `ZoomSDKResolution` |
| `getSubscribeId()` | Get user ID | `uint32_t` |

### YUVRawDataI420 Methods

| Method | Description | Returns |
|--------|-------------|---------|
| `GetStreamWidth()` | Video width | `uint32_t` |
| `GetStreamHeight()` | Video height | `uint32_t` |
| `GetYBuffer()` | Y plane buffer | `char*` |
| `GetUBuffer()` | U plane buffer | `char*` |
| `GetVBuffer()` | V plane buffer | `char*` |
| `GetBufferLen()` | Total buffer length | `uint32_t` |
| `GetRotation()` | Rotation angle | `int` |

**Video Format:**
- YUV420 (I420) planar format
- Y plane: `width * height` bytes
- U plane: `(width/2) * (height/2)` bytes
- V plane: `(width/2) * (height/2)` bytes
- Total size: `width * height * 1.5` bytes
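
The plane sizes above translate directly into a copy routine. This sketch packs the three planes in Y, U, V order; `PackI420Frame` is a hypothetical helper, and it assumes even dimensions and planes without row padding:

```cpp
#include <cstddef>
#include <cstdint>
#include <vector>

// Hypothetical helper: copies the Y, U and V planes into one contiguous frame.
// Assumes even width/height and tightly packed planes (no row padding).
std::vector<char> PackI420Frame(const char* y, const char* u, const char* v,
                                std::uint32_t width, std::uint32_t height) {
    const std::size_t ySize = static_cast<std::size_t>(width) * height;
    const std::size_t uvSize = static_cast<std::size_t>(width / 2) * (height / 2);

    std::vector<char> frame;
    frame.reserve(ySize + 2 * uvSize);
    frame.insert(frame.end(), y, y + ySize);
    frame.insert(frame.end(), u, u + uvSize);
    frame.insert(frame.end(), v, v + uvSize);
    return frame;
}
```

A 1280x720 frame comes to 921600 + 2 × 230400 = 1382400 bytes. When writing frames to disk, open the file with `std::ios::binary` so Windows does not translate newline bytes.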

### AudioRawData Methods

| Method | Description | Returns |
|--------|-------------|---------|
| `GetBuffer()` | Audio buffer | `char*` |
| `GetBufferLen()` | Buffer length (bytes) | `uint32_t` |
| `GetSampleRate()` | Sample rate (Hz) | `uint32_t` |
| `GetChannelNum()` | Number of channels | `uint32_t` |
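
`GetBuffer()` returns raw bytes, so every two bytes form one signed little-endian sample. As a sketch, the hypothetical `PeakAmplitude` function decodes the samples and reports the loudest one, assuming 16-bit PCM:

```cpp
#include <cstdint>
#include <cstdlib>

// Hypothetical helper: largest absolute sample value (0 to 32768) in a
// 16-bit little-endian PCM buffer. A trailing odd byte is ignored.
int PeakAmplitude(const char* buffer, std::uint32_t lengthBytes) {
    int peak = 0;
    for (std::uint32_t i = 0; i + 1 < lengthBytes; i += 2) {
        // Go through unsigned char so negative char values do not sign-extend
        const unsigned lo = static_cast<unsigned char>(buffer[i]);
        const unsigned hi = static_cast<unsigned char>(buffer[i + 1]);
        int sample = static_cast<int>(lo | (hi << 8));
        if (sample >= 0x8000) sample -= 0x10000;  // reinterpret as two's complement
        const int magnitude = std::abs(sample);
        if (magnitude > peak) peak = magnitude;
    }
    return peak;
}
```

Logging `PeakAmplitude(data->GetBuffer(), data->GetBufferLen())` shows whether a buffer is pure silence (0) before it is written to disk.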

### Error Codes (SDKError)

| Code | Description |
|------|-------------|
| `SDKERR_SUCCESS` | Success |
| `SDKERR_INVALID_PARAMETER` | Invalid parameter |
| `SDKERR_UNINITIALIZE` | SDK not initialized |
| `SDKERR_UNAUTHENTICATION` | Not authenticated |
| `SDKERR_NO_PERMISSION` | No permission |
| `SDKERR_NO_AUDIODEVICE_ISFOUND` | No audio device |
| `SDKERR_NO_VIDEODEVICE_ISFOUND` | No video device |
| `SDKERR_INTERNAL_ERROR` | Internal error |
| `SDKERR_SERVICE_FAILED` | Service failed |
| `SDKERR_MEMORY_FAILED` | Memory allocation failed |
| `SDKERR_TOO_FREQUENT_CALL` | API called too frequently |
| `SDKERR_WRONG_USAGE` | Wrong API usage |

### Authentication Results (AuthResult)

| Result | Description |
|--------|-------------|
| `AUTHRET_SUCCESS` | Authentication successful |
| `AUTHRET_KEYORSECRETEMPTY` | Key or secret empty |
| `AUTHRET_JWTTOKENWRONG` | JWT token invalid |
| `AUTHRET_OVERTIME` | Operation timed out |

### Meeting Status (MeetingStatus)

| Status | Description |
|--------|-------------|
| `MEETING_STATUS_IDLE` | No meeting |
| `MEETING_STATUS_CONNECTING` | Connecting |
| `MEETING_STATUS_INMEETING` | In meeting |
| `MEETING_STATUS_RECONNECTING` | Reconnecting |
| `MEETING_STATUS_FAILED` | Failed |
| `MEETING_STATUS_ENDED` | Meeting ended |
| `MEETING_STATUS_WAITINGFORHOST` | Waiting for host |
| `MEETING_STATUS_DISCONNECTING` | Disconnecting |

## Troubleshooting

### Common Build Errors

#### Error: Cannot open include file 'json/json.h'

**Cause**: jsoncpp include path not configured

**Fix**:
1. Ensure vcpkg installed jsoncpp: `.\vcpkg install jsoncpp:x64-windows`
2. Add to **Additional Include Directories**:
   ```
   C:\vcpkg\packages\jsoncpp_x64-windows\include
   ```
3. Or, if the project has a `vcpkg.json` manifest, set Project Properties → vcpkg → Use Vcpkg Manifest to Yes

#### Error: unresolved external symbol "InitSDK"

**Cause**: sdk.lib not linked

**Fix**:
1. Add to **Additional Library Directories**:
   ```
   $(SolutionDir)SDK\$(PlatformTarget)\lib
   ```
2. Add to **Additional Dependencies**:
   ```
   sdk.lib
   ```

#### Error: sdk.dll not found when running

**Cause**: DLLs not copied to output directory

**Fix**: Add Post-Build Event:
```cmd
xcopy /Y /D "$(SolutionDir)SDK\$(PlatformTarget)\bin\*.*" "$(OutDir)"
```

### Runtime Errors

#### Error: InitSDK returns SDKERR_INTERNAL_ERROR

**Cause**: Invalid SDK initialization parameters or missing DLLs

**Fix**:
1. Ensure all SDK DLLs are in the same directory as the `.exe`
2. Check that the `InitParam` values are valid
3. Ensure `strWebDomain` is `L"https://zoom.us"`

#### Error: SDKAuth returns AUTHRET_JWTTOKENWRONG

**Cause**: Invalid JWT token

**Fix**:
1. Verify JWT token is correctly generated with SDK Key and Secret
2. Check token expiration time (iat and exp)
3. Ensure meeting number in JWT matches meeting number in join request
4. See [authorization.md](../../references/authorization.md) for JWT generation
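
The time claims can be sanity-checked locally before calling `SDKAuth()`. In this sketch `CheckJwtTimes` is hypothetical, all values are Unix timestamps in seconds, and the 30-minute minimum and 48-hour maximum lifetimes are assumptions to confirm against the current Zoom documentation:

```cpp
#include <cstdint>
#include <string>

// Assumed lifetime limits; confirm against the Zoom authorization docs
const std::int64_t kMinLifetimeSec = 30 * 60;
const std::int64_t kMaxLifetimeSec = 48 * 60 * 60;

// Hypothetical helper: returns an empty string when the claims look plausible,
// otherwise a description of the first problem found
std::string CheckJwtTimes(std::int64_t iat, std::int64_t exp, std::int64_t now) {
    if (iat > now) return "iat is in the future";
    if (exp <= now) return "token has expired";
    const std::int64_t lifetime = exp - iat;
    if (lifetime < kMinLifetimeSec) return "lifetime is too short";
    if (lifetime > kMaxLifetimeSec) return "lifetime is too long";
    return "";
}
```

An `iat` in the future usually points to clock skew or to a timestamp written in milliseconds instead of seconds.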

#### Error: Join returns SDKERR_INVALID_PARAMETER

**Cause**: Invalid join parameters

**Fix**:
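1. Verify the meeting number is correct and stored as a `UINT64`
2. Check that the meeting password is valid
3. Ensure `userName` is not empty
4. Convert strings to `wchar_t*` correctly, and keep the owning `std::wstring` alive until `Join()` returns: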
   ```cpp
   std::wstring userName = L"Bot User";
   params.userName = userName.c_str();
   ```
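
Meeting numbers copied from an invitation often contain spaces, and `std::stoull("123 456 7890")` stops at the first space and returns 123. A minimal sketch of a stricter parser; `ParseMeetingNumber` is a hypothetical helper, and treating spaces and dashes as separators is an assumption:

```cpp
#include <cstdint>
#include <string>

// Hypothetical helper: accepts digits separated by spaces or dashes.
// Leaves `out` untouched and returns false on any other input.
bool ParseMeetingNumber(const std::string& text, std::uint64_t& out) {
    std::uint64_t value = 0;
    int digits = 0;
    for (char c : text) {
        if (c == ' ' || c == '-') continue;    // assumed separators
        if (c < '0' || c > '9') return false;
        if (++digits > 19) return false;       // 19 digits always fit in 64 bits
        value = value * 10 + static_cast<std::uint64_t>(c - '0');
    }
    if (digits == 0) return false;
    out = value;
    return true;
}
```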

#### Cannot start raw recording

**Cause**: No recording permission

**Fix**:
1. Wait for host to grant recording permission
2. Use `RequestLocalRecordingPrivilege()` to request permission
3. Or use `app_privilege_token` in JoinParam:
   ```cpp
   params.app_privilege_token = recording_token.c_str();
   ```
4. Or join as host using `onBehalfToken`

### Video/Audio Issues

#### YUV video file is corrupted when played

**Cause**: Mixed resolutions or incorrect parameters

**Fix**:
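1. Check the console output for resolution changes
2. Start a new file whenever the resolution changes, since raw YUV has no header and is decoded at one fixed frame size
3. Verify that `-video_size` in the ffmpeg command matches the actual resolution: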
   ```cmd
   ffmpeg -video_size 1280x720 -pixel_format yuv420p -f rawvideo -i output.yuv output.mp4
   ```
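
Splitting the output on resolution changes can be sketched as a small tracker that also records the frame size in the file name. The `YuvSegmenter` class and the file name pattern are hypothetical:

```cpp
#include <cstdint>
#include <string>

// Hypothetical helper: decides when a new .yuv file is needed
class YuvSegmenter {
public:
    // Returns true for the first frame and whenever the frame size changes
    bool NeedsNewFile(std::uint32_t width, std::uint32_t height) {
        if (segment_ > 0 && width == width_ && height == height_) return false;
        width_ = width;
        height_ = height;
        ++segment_;
        return true;
    }

    // Hypothetical pattern: output_<segment>_<width>x<height>.yuv
    std::string FileName() const {
        return "output_" + std::to_string(segment_) + "_" +
               std::to_string(width_) + "x" + std::to_string(height_) + ".yuv";
    }

private:
    std::uint32_t width_ = 0;
    std::uint32_t height_ = 0;
    int segment_ = 0;
};
```

Call `NeedsNewFile(data->GetStreamWidth(), data->GetStreamHeight())` for each frame and reopen the output under `FileName()` when it returns `true`; the name then supplies the `-video_size` value for ffmpeg.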

#### Audio file has no sound

**Cause**: Wrong audio format parameters

**Fix**:
1. Check audio sample rate: `data->GetSampleRate()`
2. Verify channel count: `data->GetChannelNum()`
3. Use correct ffmpeg parameters:
   ```cmd
   ffplay -f s16le -ar 32000 -ac 1 audio.pcm
   ```
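
Raw PCM carries no format information, which is why the playback parameters must be supplied by hand. One alternative is to prefix the data with a standard 44-byte WAV header. A sketch, assuming 16-bit samples and a known data length; `MakeWavHeader` is a hypothetical helper:

```cpp
#include <cstdint>
#include <vector>

// Hypothetical helper: builds a 44-byte RIFF/WAVE header for 16-bit PCM
std::vector<std::uint8_t> MakeWavHeader(std::uint32_t sampleRate,
                                        std::uint32_t channels,
                                        std::uint32_t dataBytes) {
    std::vector<std::uint8_t> header;
    // Appends a four-character chunk tag
    auto tag = [&header](const char* s) { header.insert(header.end(), s, s + 4); };
    // Appends the low `bytes` bytes of `value` in little-endian order
    auto put = [&header](std::uint32_t value, int bytes) {
        for (int i = 0; i < bytes; ++i) {
            header.push_back(static_cast<std::uint8_t>(value >> (8 * i)));
        }
    };

    const std::uint32_t blockAlign = channels * 2;  // bytes per sample frame

    tag("RIFF");
    put(36 + dataBytes, 4);             // size of everything after this field
    tag("WAVE");
    tag("fmt ");
    put(16, 4);                         // fmt chunk size
    put(1, 2);                          // format 1 = integer PCM
    put(channels, 2);
    put(sampleRate, 4);
    put(sampleRate * blockAlign, 4);    // bytes per second
    put(blockAlign, 2);
    put(16, 2);                         // bits per sample
    tag("data");
    put(dataBytes, 4);
    return header;
}
```

The final length is unknown while recording, so write the header with `dataBytes` set to 0, then seek back to the start and rewrite it when the recording stops.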

#### Video subscription fails

**Cause**: Not in meeting or no recording permission

**Fix**:
1. Ensure you're in the meeting (`MEETING_STATUS_INMEETING`)
2. Check recording permission: `CanStartRecording()`
3. Start raw recording: `StartRawRecording()`
4. Subscribe only after raw recording has started
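
These conditions depend on each other: permission matters only once in the meeting, and the subscription needs a running raw recording. A sketch that reports the first unmet step; the enum, the function, and the three flags are hypothetical values your app would track:

```cpp
// Hypothetical list of actions, in the order they have to happen
enum class RawDataStep {
    WaitForMeeting,     // status is not yet MEETING_STATUS_INMEETING
    RequestPrivilege,   // CanStartRecording() did not succeed
    StartRawRecording,  // StartRawRecording() has not succeeded yet
    Subscribe           // all prerequisites are met
};

// Hypothetical helper: returns the first step that is still outstanding
RawDataStep NextRawDataStep(bool inMeeting, bool canRecord, bool rawRecording) {
    if (!inMeeting) return RawDataStep::WaitForMeeting;
    if (!canRecord) return RawDataStep::RequestPrivilege;
    if (!rawRecording) return RawDataStep::StartRawRecording;
    return RawDataStep::Subscribe;
}
```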

## Cleanup

```cpp
void CleanSDK() {
    // Unsubscribe from raw data
    if (videoHelper) {
        videoHelper->unSubscribe();
        videoHelper = nullptr;
    }
    
    if (audioHelper) {
        audioHelper->unSubscribe();
        audioHelper = nullptr;
    }
    
    // Destroy services
    if (authService) {
        DestroyAuthService(authService);
        authService = nullptr;
    }
    
    if (meetingService) {
        DestroyMeetingService(meetingService);
        meetingService = nullptr;
    }
    
    // Clean up SDK
    CleanUPSDK();
}
```
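
To make sure `CleanSDK()` also runs on early returns and caught exceptions, it can be tied to a scope. A minimal RAII sketch; `ScopeExit` is a hypothetical class, and it assumes the cleanup function does not throw:

```cpp
#include <functional>
#include <utility>

// Hypothetical scope guard: runs the stored function when it goes out of scope
class ScopeExit {
public:
    explicit ScopeExit(std::function<void()> fn) : fn_(std::move(fn)) {}
    ~ScopeExit() {
        if (fn_) fn_();  // assumption: fn_ does not throw
    }

    // Non-copyable, so the cleanup runs exactly once
    ScopeExit(const ScopeExit&) = delete;
    ScopeExit& operator=(const ScopeExit&) = delete;

private:
    std::function<void()> fn_;
};
```

Declare `ScopeExit cleanup(CleanSDK);` right after `InitSDK` succeeds, so cleanup is skipped when initialization fails.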

## Docker Support (Windows Containers)

### Dockerfile

```dockerfile
# Use Windows Server Core
FROM mcr.microsoft.com/windows/servercore:ltsc2022

# Install Visual C++ Redistributables
ADD https://aka.ms/vs/17/release/vc_redist.x64.exe C:\vcredist.exe
RUN C:\vcredist.exe /install /quiet /norestart

# Copy your application
WORKDIR C:\app
COPY SDK C:\app\SDK
COPY x64\Release\YourApp.exe C:\app\
COPY config.json C:\app\

CMD ["C:\\app\\YourApp.exe"]
```

**Note**: Windows containers require Windows-based Docker host. GUI applications are supported but won't display UI.

## Authentication Requirements (2026 Update)

> **Important**: Beginning **March 2, 2026**, apps joining meetings outside their account must be authorized.

Options:
- **App Privilege Token (OBF)** - Recommended for bots (`app_privilege_token`)
- **ZAK Token** - Zoom Access Key (`userZAK`)
- **On Behalf Token** - For specific use cases (`onBehalfToken`)

See [bot-authentication.md](../../references/bot-authentication.md) for details.

## Resources

- **Official docs**: https://developers.zoom.us/docs/meeting-sdk/windows/
- **API Reference**: https://marketplacefront.zoom.us/sdk/meeting/windows/annotated.html
- **Sample code**: https://github.com/zoom/meetingsdk-windows-raw-recording-sample
- **Developer forum**: https://devforum.zoom.us/
