# Common Build Errors and Solutions

## SDK Header Dependency Issues

Several Zoom Windows SDK headers use types without including the headers that define them, which causes compilation errors. This guide covers those errors, the related interface-implementation errors, and their solutions.

---

## Error 1: `uint32_t` Undefined

### Symptoms

```
Error C2061: syntax error: identifier 'uint32_t'
Error C3646: 'GetAudioJoinType': unknown override specifier
Error C2059: syntax error: ')'
Error C2238: unexpected token(s) preceding ';'
```

Errors occur in SDK headers:
- `rawdata/rawdata_renderer_interface.h` (lines 57, 65)
- `meeting_service_components/meeting_participants_ctrl_interface.h` (line 139; if the `GetAudioJoinType` errors persist after adding `<cstdint>`, see Error 2)

### Root Cause

The SDK headers use `uint32_t` but don't include `<cstdint>`, the standard header that declares it.

### Solution

**Add `#include <cstdint>` to every file that includes SDK headers**, right after `<windows.h>`:

```cpp
// YourListener.h
#pragma once
#include <windows.h>
#include <cstdint>  // CRITICAL: Must come before SDK headers!
#include <auth_service_interface.h>
```

**Required in**:
- All `.h` files that include SDK headers
- `main.cpp` or any `.cpp` that includes SDK headers directly

### Critical Include Order

```cpp
// 1. Windows header FIRST
#include <windows.h>

// 2. Standard int types SECOND (for uint32_t)
#include <cstdint>

// 3. Other standard headers
#include <iostream>
#include <vector>

// 4. Zoom SDK headers LAST
#include <zoom_sdk.h>
#include <meeting_service_interface.h>
```

**This order is MANDATORY and must be followed in every file!**
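
Order matters because `#include` is textual substitution: a name must be declared above the line that uses it. A minimal sketch, where `IMockRenderer`, `MockRenderer`, and `GetUserId` are hypothetical stand-ins rather than SDK names:

```cpp
#include <cstdint>  // Declares uint32_t before the "SDK" code below uses it

// --- Hypothetical stand-in for an SDK header with no #include <cstdint> ---
class IMockRenderer {
public:
    virtual ~IMockRenderer() = default;
    // Unqualified uint32_t: relies on an earlier include having declared it
    virtual uint32_t GetUserId() const = 0;
};
// --- End of stand-in header ---

// Hypothetical application class built on the stand-in interface
class MockRenderer : public IMockRenderer {
public:
    explicit MockRenderer(uint32_t id) : id_(id) {}
    uint32_t GetUserId() const override { return id_; }

private:
    uint32_t id_;
};
```

Moving the `#include` to the bottom of this file should produce an undeclared-type error on the `GetUserId` line. Strictly, the C++ standard only guarantees `std::uint32_t` from `<cstdint>`; MSVC, GCC, and Clang toolchains also expose the global `uint32_t` in practice.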

---

## Error 2: `AudioType` Undefined

### Symptoms

```
Error C3646: 'GetAudioJoinType': unknown override specifier
Error C2059: syntax error: ')'
```

Error occurs when including:
```cpp
#include <meeting_service_components/meeting_participants_ctrl_interface.h>
```

### Root Cause

`meeting_participants_ctrl_interface.h` uses the `AudioType` enum (line 139) but doesn't include `meeting_audio_interface.h`, where `AudioType` is defined.

### Solution

**Include `meeting_audio_interface.h` BEFORE `meeting_participants_ctrl_interface.h`**:

```cpp
// Correct order
#include <meeting_service_components/meeting_audio_interface.h>      // FIRST
#include <meeting_service_components/meeting_participants_ctrl_interface.h>  // SECOND
```

**Wrong order will fail**:
```cpp
// ❌ This will cause errors!
#include <meeting_service_components/meeting_participants_ctrl_interface.h>
#include <meeting_service_components/meeting_audio_interface.h>
```
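
The sketch below flattens the two headers into one file to show the dependency. `MockAudioType`, its enumerators, `IMockUserInfo`, `MockUser`, and `GetMockJoinType` are placeholders for illustration, not the SDK's declarations:

```cpp
// --- Hypothetical stand-in for meeting_audio_interface.h (must come first) ---
enum MockAudioType { MockAudio_None, MockAudio_VoIP };

// --- Hypothetical stand-in for meeting_participants_ctrl_interface.h ---
class IMockUserInfo {
public:
    virtual ~IMockUserInfo() = default;
    // Needs MockAudioType to be declared above this line
    virtual MockAudioType GetMockJoinType() const = 0;
};

// Hypothetical implementation that reports a fixed audio type
class MockUser : public IMockUserInfo {
public:
    MockAudioType GetMockJoinType() const override { return MockAudio_VoIP; }
};
```

Swapping the first two sections leaves the return type undeclared. MSVC then tends to read the unknown type as the member's name and the method name as a trailing specifier, which would explain why C3646 blames `GetAudioJoinType` in the error above rather than the missing enum.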

---

## Error 3: `YUVRawDataI420` Incomplete Type

### Symptoms

```
Error: use of undefined type 'YUVRawDataI420'
Error: incomplete type is not allowed
```

### Root Cause

`rawdata/rawdata_renderer_interface.h` only forward-declares `YUVRawDataI420`:
```cpp
class YUVRawDataI420;  // Forward declaration only!
```

The full class definition is in `zoom_sdk_raw_data_def.h`.

### Solution

**Include `zoom_sdk_raw_data_def.h` in your renderer delegate header**:

```cpp
// YourRendererDelegate.h
#pragma once
#include <windows.h>
#include <cstdint>
#include <rawdata/rawdata_renderer_interface.h>
#include <zoom_sdk_raw_data_def.h>  // Full YUVRawDataI420 definition
```
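
A forward declaration is enough to declare a pointer parameter, but calling a member through that pointer needs the full definition. A minimal sketch, where `MockFrame`, `IMockRendererDelegate`, `FrameSizeDelegate`, and their methods are hypothetical names standing in for the SDK types:

```cpp
#include <cstddef>

// --- Hypothetical stand-in for rawdata_renderer_interface.h ---
class MockFrame;  // Forward declaration: sufficient for the pointer below

class IMockRendererDelegate {
public:
    virtual ~IMockRendererDelegate() = default;
    virtual void onFrame(MockFrame* frame) = 0;
};

// --- Hypothetical stand-in for zoom_sdk_raw_data_def.h ---
class MockFrame {
public:
    MockFrame(std::size_t width, std::size_t height)
        : width_(width), height_(height) {}
    std::size_t Width() const { return width_; }
    std::size_t Height() const { return height_; }

private:
    std::size_t width_;
    std::size_t height_;
};

// Hypothetical delegate: member access below requires the complete type
class FrameSizeDelegate : public IMockRendererDelegate {
public:
    void onFrame(MockFrame* frame) override {
        if (frame == nullptr) return;
        // I420: full-size Y plane plus quarter-size U and V planes
        // (assumes even dimensions and no row padding)
        lastBytes_ = frame->Width() * frame->Height() * 3 / 2;
    }
    std::size_t LastBytes() const { return lastBytes_; }

private:
    std::size_t lastBytes_ = 0;
};
```

Deleting the full `MockFrame` definition leaves the interface compiling but breaks `onFrame`, so the error surfaces in your delegate rather than in the SDK header.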

---

## Error 4: Abstract Class Cannot Be Instantiated

### Symptoms

```
Error C2259: 'MeetingServiceEventListener': cannot instantiate abstract class
Error: pure virtual function "IMeetingServiceEvent::onUserNetworkStatusChanged" has no overrider
Error: pure virtual function "IMeetingServiceEvent::onAppSignalPanelUpdated" has no overrider
```

### Root Cause

The listener class does not override every pure virtual method (marked `= 0`) of the SDK interface it derives from, so it remains abstract.

### Solution

**Implement ALL pure virtual methods** from the SDK interface.

For `IMeetingServiceEvent` (SDK v6.7.2.26830):
```cpp
class MyMeetingListener : public IMeetingServiceEvent {
public:
    // Required by ALL versions
    void onMeetingStatusChanged(MeetingStatus status, int iResult) override;
    void onMeetingStatisticsWarningNotification(StatisticsWarningType type) override;
    void onMeetingParameterNotification(const MeetingParameter* param) override;
    void onSuspendParticipantsActivities() override;
    void onAICompanionActiveChangeNotice(bool isActive) override;
    void onMeetingTopicChanged(const zchar_t* sTopic) override;
    void onMeetingFullToWatchLiveStream(const zchar_t* sLiveStreamUrl) override;
    void onUserNetworkStatusChanged(MeetingComponentType type, ConnectionQuality level, 
                                   unsigned int userId, bool uplink) override;
    
    // Required when WIN32 is defined
    #if defined(WIN32)
    void onAppSignalPanelUpdated(IMeetingAppSignalHandler* pHandler) override;
    #endif
};
```

### How to Find All Required Methods

1. Open the SDK header file (e.g., `meeting_service_interface.h`)
2. Search for the interface class (e.g., `class IMeetingServiceEvent`)
3. Look for all methods marked with `= 0` (pure virtual)
4. Implement every single one

**Example from SDK header** (parameter lists elided as `...`):
```cpp
class IMeetingServiceEvent {
public:
    virtual void onMeetingStatusChanged(...) = 0;  // Must implement!
    virtual void onMeetingStatisticsWarningNotification(...) = 0;  // Must implement!
    // ... etc
};
```
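
One way to catch a missed method at the class definition, rather than wherever the listener is first instantiated, is a `std::is_abstract` check. A minimal sketch, where `IMockEvent`, its callbacks, and both listeners are hypothetical names:

```cpp
#include <type_traits>

// Hypothetical interface with two pure virtual callbacks
class IMockEvent {
public:
    virtual ~IMockEvent() = default;
    virtual void onStatusChanged(int status) = 0;
    virtual void onTopicChanged(const char* topic) = 0;
};

// Overrides only one callback, so it is still abstract
class PartialListener : public IMockEvent {
public:
    void onStatusChanged(int /*status*/) override {}
};

// Overrides both callbacks; empty bodies are enough to make it concrete
class CompleteListener : public IMockEvent {
public:
    void onStatusChanged(int /*status*/) override {}
    void onTopicChanged(const char* /*topic*/) override {}
};

static_assert(std::is_abstract<PartialListener>::value,
              "PartialListener is missing onTopicChanged");
static_assert(!std::is_abstract<CompleteListener>::value,
              "CompleteListener must override every pure virtual method");
```

Placing the second kind of assertion under each real listener should flag newly added pure virtual methods as soon as you upgrade the SDK headers.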

---

## Error 5: Override Specifier Did Not Override

### Symptoms

```
Error C3668: method with override specifier 'override' did not override any base class methods
```

### Root Cause

The method signature doesn't exactly match the base class declaration, or the method doesn't exist in the SDK interface for this build (usually because conditional compilation excluded it).

### Solution

**Check for conditional compilation**:

```cpp
// ❌ Wrong: Will fail if WIN32 is not defined
void onNotificationServiceStatus(...) override;

// ✅ Correct: Match SDK's conditional compilation
#if defined(WIN32)
void onNotificationServiceStatus(...) override;
#endif
```

**Verify method signature matches exactly**:
- Parameter count, order, and types must match
- `const` qualifiers must match, both on the method itself and on pointed-to types (`const zchar_t*` is not `zchar_t*`)
- Parameter names don't matter
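
Removing `override` silences C3668 but does not fix the mismatch. The sketch below shows what can happen instead; `IMockTopicEvent`, `onTopic`, `Dispatch`, and both listeners are hypothetical, and the base method is deliberately non-pure so that the faulty class still compiles:

```cpp
#include <string>

// Hypothetical interface with a default implementation
class IMockTopicEvent {
public:
    virtual ~IMockTopicEvent() = default;
    virtual std::string onTopic(const char* topic) {
        return std::string("base:") + topic;
    }
};

// Drops const from the pointee: this hides the base method instead of
// overriding it. Adding `override` here would turn it into a compile error.
class HidingListener : public IMockTopicEvent {
public:
    std::string onTopic(char* topic) { return std::string("derived:") + topic; }
};

// Same parameter type, different parameter name: a valid override
class MatchingListener : public IMockTopicEvent {
public:
    std::string onTopic(const char* newTopic) override {
        return std::string("derived:") + newTopic;
    }
};

// Calls through the base class, as a library invoking a callback would
std::string Dispatch(IMockTopicEvent& listener) {
    return listener.onTopic("standup");
}
```

`Dispatch` returns `"base:standup"` for a `HidingListener` and `"derived:standup"` for a `MatchingListener`, so keeping `override` and correcting the signature is the safer fix.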

---

## Complete Include Template

### For Main Application File

```cpp
// main.cpp
#include <windows.h>
#include <cstdint>
#include <iostream>
#include <fstream>
#include <string>
#include <thread>
#include <chrono>

// Zoom SDK headers - ORDER MATTERS!
#include <zoom_sdk.h>
#include <auth_service_interface.h>
#include <meeting_service_interface.h>
#include <meeting_service_components/meeting_recording_interface.h>
#include <meeting_service_components/meeting_audio_interface.h>  // BEFORE participants!
#include <meeting_service_components/meeting_participants_ctrl_interface.h>
#include <rawdata/zoom_rawdata_api.h>
#include <rawdata/rawdata_renderer_interface.h>

// Third-party libraries
#include <json/json.h>

// Your headers
#include "AuthServiceEventListener.h"
#include "MeetingServiceEventListener.h"
#include "ZoomSDKRendererDelegate.h"
```

### For Event Listener Headers

```cpp
// AuthServiceEventListener.h
#pragma once
#include <windows.h>
#include <cstdint>
#include <auth_service_interface.h>
#include <iostream>

using namespace ZOOM_SDK_NAMESPACE;

class AuthServiceEventListener : public IAuthServiceEvent {
public:
    // ... methods ...
};
```

### For Renderer Delegate Headers

```cpp
// ZoomSDKRendererDelegate.h
#pragma once
#include <windows.h>
#include <cstdint>
#include <rawdata/rawdata_renderer_interface.h>
#include <zoom_sdk_raw_data_def.h>
#include <fstream>
#include <iostream>

using namespace ZOOM_SDK_NAMESPACE;

class ZoomSDKRendererDelegate : public IZoomSDKRendererDelegate {
public:
    // ... methods ...
};
```

---

## Preprocessor Definitions

### Required Definition: WIN32

For correct SDK interface behavior, define `WIN32` in project settings:

**Visual Studio `.vcxproj`** (Debug configuration shown; add `WIN32` to every configuration and platform you build):
```xml
<PreprocessorDefinitions>WIN32;_DEBUG;_CONSOLE;%(PreprocessorDefinitions)</PreprocessorDefinitions>
```

**CMake**:
```cmake
target_compile_definitions(YourTarget PRIVATE WIN32)
```

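**Why**: The SDK uses `#if defined(WIN32)` to conditionally declare platform-specific methods. MSVC predefines `_WIN32` but not `WIN32`. If `WIN32` is undefined when an SDK header is parsed, those methods are left out of the interface, and any unguarded `override` of them fails with C3668.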
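
A preprocessor check can turn a missing project setting into one readable error. A minimal sketch, where `IMockService`, `MockServiceListener`, and their callbacks are hypothetical stand-ins for an SDK interface with a `WIN32`-only method:

```cpp
// Fail early on Windows builds whose project settings omit WIN32.
// Assumption: this check sits above <windows.h>, which may define WIN32 itself.
#if defined(_WIN32) && !defined(WIN32)
#error "Add WIN32 to the project's preprocessor definitions"
#endif

#include <type_traits>

// Hypothetical interface whose method set depends on WIN32
class IMockService {
public:
    virtual ~IMockService() = default;
    virtual void onAlways() = 0;
#if defined(WIN32)
    virtual void onWindowsOnly() = 0;
#endif
};

// Mirrors the interface's guard, so it is concrete with or without WIN32
class MockServiceListener : public IMockService {
public:
    void onAlways() override {}
#if defined(WIN32)
    void onWindowsOnly() override {}
#endif
};

static_assert(!std::is_abstract<MockServiceListener>::value,
              "Listener guards must match the interface guards");
```

Defining the macro at project level also keeps every translation unit seeing the same class layout, regardless of include order.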

---

## Quick Troubleshooting Checklist

When you get build errors:

- [ ] Is `<windows.h>` the FIRST include?
- [ ] Is `<cstdint>` included after `<windows.h>` in every file that includes SDK headers?
- [ ] Is `<cstdint>` included BEFORE any SDK headers?
- [ ] Is `meeting_audio_interface.h` included before `meeting_participants_ctrl_interface.h`?
- [ ] Is `zoom_sdk_raw_data_def.h` included for raw data delegates?
- [ ] Are ALL pure virtual methods implemented?
- [ ] Is `WIN32` defined in preprocessor definitions?
- [ ] Do method signatures exactly match the SDK interface (including `const`)?
- [ ] Are conditional methods (`#if defined(WIN32)`) handled correctly?

---

## Common Patterns for Each Error

### Pattern: "identifier 'X' is undefined"
- Missing include for the header that defines `X`
- Wrong include order (SDK header before `<cstdint>`)

### Pattern: "unknown override specifier"
- A type used in the method signature is undefined
- Usually means a missing include or wrong include order

### Pattern: "cannot instantiate abstract class"
- Missing pure virtual method implementation
- Check the SDK header for ALL methods with `= 0`

### Pattern: "incomplete type"
- Only a forward declaration is available
- Include the header with the full definition

### Pattern: "did not override any base class methods"
- Method doesn't exist in the interface (check conditional compilation)
- Method signature doesn't match exactly

---

## SDK Version Differences

SDK versions may have different required methods. Always check your specific SDK version's headers.

**To check required methods**:
```bash
# Search for pure virtual methods in interface
grep "= 0" SDK/x64/h/meeting_service_interface.h
```
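
A line-based `grep` prints only one line of a declaration that wraps, which may not be the line holding the method name. The sketch below matches whole declarations with a regular expression instead. `ReadFile` and `FindPureVirtuals` are hypothetical helpers, and the pattern is a heuristic rather than a C++ parser:

```cpp
#include <fstream>
#include <regex>
#include <sstream>
#include <string>
#include <vector>

// Hypothetical helper: returns the file's contents (empty if it can't be read)
std::string ReadFile(const std::string& path) {
    std::ifstream in(path);
    std::ostringstream text;
    text << in.rdbuf();
    return text.str();
}

// Hypothetical helper: returns the names of methods declared "virtual ... = 0;".
// Assumes comments don't contain the word "virtual"; #if blocks are not evaluated.
std::vector<std::string> FindPureVirtuals(const std::string& header) {
    // virtual <return type> <name>(<params>) <qualifiers> = 0;
    // [^;{}] also matches newlines, so wrapped declarations are handled.
    static const std::regex pureVirtual(
        R"(virtual\s[^;{}]*?(\w+)\s*\([^;{}]*\)[^;{}()]*=\s*0\s*;)");

    std::vector<std::string> names;
    std::sregex_iterator it(header.begin(), header.end(), pureVirtual);
    for (const std::sregex_iterator end; it != end; ++it) {
        names.push_back((*it)[1].str());  // Capture group 1 is the method name
    }
    return names;
}
```

Calling `FindPureVirtuals(ReadFile("SDK/x64/h/meeting_service_interface.h"))` for two SDK versions and comparing the results gives a quick view of which callbacks were added or removed.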

**SDK v6.7.2.26830 requirements**:
- `IMeetingServiceEvent`: 9 methods (8 + 1 WIN32-specific)
- `IAuthServiceEvent`: 6 methods (5 + 1 WIN32-specific)
- `IZoomSDKRendererDelegate`: 3 methods

---

## MSBuild Command Pattern

When building from Git Bash on Windows, use this invocation pattern:

```bash
# Git Bash: Unix-style path for the exe, //p: (double slash) for switches
"/c/Program Files (x86)/Microsoft Visual Studio/2022/BuildTools/MSBuild/Current/Bin/MSBuild.exe" \
  "C:\tempsdk\zoom-windows-sdk-sample\ZoomSDKSample.vcxproj" \
  //p:Configuration=Release //p:Platform=x64
```

**Key gotchas:**
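- Use forward slashes for the MSBuild exe path (`/c/Program Files/...`)
- Use `//p:`, not `/p:`, because Git Bash treats an argument with a single leading slash as a Unix path and rewrites it (MSBuild also accepts `-p:`, which avoids the conversion)
- Use `//t:Rebuild` for clean rebuilds
- The `.vcxproj` path can use either forward slashes or backslashes; quote it if it uses backslashes so the shell doesn't strip them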

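**From cmd.exe** (normal Windows paths). In PowerShell, prefix the quoted exe path with the call operator `&` and continue lines with a backtick instead of `^`: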
```cmd
"C:\Program Files (x86)\Microsoft Visual Studio\2022\BuildTools\MSBuild\Current\Bin\MSBuild.exe" ^
  ZoomSDKSample.vcxproj /p:Configuration=Release /p:Platform=x64
```

---

## See Also

- [Windows Message Loop](windows-message-loop.md) - Runtime callback issues
- [Virtual Method Implementation](../references/interface-methods.md) - Complete method listings
- [Authentication Pattern](../examples/authentication-pattern.md) - Getting started
