# Common Issues & Troubleshooting Checklist

## Quick Diagnostic Workflow

### Build Issues vs Runtime Issues

- **Build issues** = Problems during compilation (Visual Studio errors)
- **Runtime issues** = Problems when running the executable (authentication, joining meetings)

Use this flowchart:

```
Does your code compile?
├─ NO  → See "Build Issues Checklist" below
└─ YES → Does authentication succeed?
          ├─ NO  → See "Authentication Timeout" and "Authentication Fails with Error Code" below
          └─ YES → Does meeting join succeed?
                   ├─ NO  → See "Meeting Join Fails" below
                   └─ YES → Does video capture work?
                            ├─ NO  → See "Video Capture Issues" below
                            └─ YES → You're all set!
```

---

## Build Issues Checklist

### ✅ Compiler Errors with `uint32_t`, `AudioType`, or `YUVRawDataI420`

**Symptoms**:
- `Error C2061: syntax error: identifier 'uint32_t'`
- `Error C3646: 'GetAudioJoinType': unknown override specifier`
- `Error: use of undefined type 'YUVRawDataI420'`

**Checklist**:
- [ ] `#include <windows.h>` is the FIRST include in every file
- [ ] `#include <cstdint>` is right after `<windows.h>` in every file
- [ ] `meeting_audio_interface.h` is included BEFORE `meeting_participants_ctrl_interface.h`
- [ ] `zoom_sdk_raw_data_def.h` is included when using raw video data

**Fix**: See [Build Errors Guide](build-errors.md) for detailed solutions.
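
The checklist above can be sketched as a single include block. The header names come from the checklist; the `meeting_service_components/` subfolder is an assumption about how the SDK's header directory is laid out, so adjust the paths to match your copy.

```cpp
// Order matters: later SDK headers rely on types declared by earlier includes.
#include <windows.h>  // 1. Always first
#include <cstdint>    // 2. Declares uint32_t

// ASSUMPTION: subfolder name; verify it against your SDK's header directory.
#include "meeting_service_components/meeting_audio_interface.h"              // 3. AudioType
#include "meeting_service_components/meeting_participants_ctrl_interface.h"  // 4. Uses AudioType

#include "zoom_sdk_raw_data_def.h"  // 5. YUVRawDataI420 (only needed for raw video)
```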

---

### ✅ "Cannot Instantiate Abstract Class" Error

**Symptoms**:
- `Error C2259: 'AuthServiceEventListener': cannot instantiate abstract class`
- `note: due to following members: 'void IAuthServiceEvent::onNotificationServiceStatus(...)': is abstract`

**Checklist**:
- [ ] Implemented ALL pure virtual methods from `IAuthServiceEvent` (6 methods)
- [ ] Implemented ALL pure virtual methods from `IMeetingServiceEvent` (9 methods)
- [ ] Included WIN32-conditional methods (`#if defined(WIN32)` blocks are compiled on Windows, so these methods are required)
- [ ] Used `override` keyword to catch signature mismatches
- [ ] Verified method signatures match SDK headers exactly

**Fix**: See [Interface Methods Guide](../references/interface-methods.md) for complete method lists.
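
A minimal sketch of how a signature mismatch causes this error. `IExampleEvent` and both listeners are hypothetical stand-ins, not SDK types.

```cpp
#include <type_traits>

// HYPOTHETICAL stand-in for an SDK event interface.
class IExampleEvent {
public:
    virtual ~IExampleEvent() = default;
    virtual void onResult(int code) = 0;
    virtual void onStatus(int status) = 0;
};

class IncompleteListener : public IExampleEvent {
public:
    void onResult(int) override {}
    // Wrong parameter type and no `override`: this compiles, but it does not
    // implement onStatus(int), so the class stays abstract.
    void onStatus(long) {}
};

class CompleteListener : public IExampleEvent {
public:
    int lastCode = -1;
    void onResult(int code) override { lastCode = code; }
    void onStatus(int) override {}  // An empty body is enough
};

static_assert(std::is_abstract<IncompleteListener>::value, "still abstract");
static_assert(!std::is_abstract<CompleteListener>::value, "can be instantiated");
```

Adding `override` to `onStatus(long)` moves the error to the mismatched line, which is much easier to diagnose than C2259 at the point of instantiation.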

---

### ✅ Linker Errors

**Symptoms**:
- `LNK2019: unresolved external symbol`
- `Error: Cannot open file 'sdk.lib'`

**Checklist**:
- [ ] Added SDK library directory to Project Properties → Linker → General → Additional Library Directories
  - `$(SolutionDir)SDK\x64\lib`
- [ ] Added `sdk.lib` to Project Properties → Linker → Input → Additional Dependencies
- [ ] Verified SDK architecture matches project architecture (both x64)
- [ ] SDK DLL (`sdk.dll`) is in the same directory as the executable or in PATH

**Fix**:
1. Right-click project → Properties
2. Configuration: All Configurations, Platform: x64
3. Linker → General → Additional Library Directories: Add `$(SolutionDir)SDK\x64\lib`
4. Linker → Input → Additional Dependencies: Add `sdk.lib`
5. Copy `SDK\x64\bin\sdk.dll` to your output directory
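
Step 4 and the architecture check can also live in source code. This sketch assumes MSVC and that the library directory from step 3 is already configured; `kIs64BitBuild` is a hypothetical helper name.

```cpp
#ifdef _MSC_VER
// Asks the MSVC linker to link sdk.lib (same effect as Additional Dependencies).
// ASSUMPTION: the library directory is already on the linker search path.
#pragma comment(lib, "sdk.lib")
#endif

// HYPOTHETICAL helper: true when pointers are 8 bytes wide.
constexpr bool kIs64BitBuild = sizeof(void*) == 8;

// Fails at compile time if the project is accidentally built as 32-bit.
static_assert(kIs64BitBuild, "Build for x64 to match the x64 SDK libraries");
```

The pointer-size check only separates 32-bit from 64-bit builds; it does not tell x64 apart from ARM64.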

---

## Runtime Issues

### ✅ Authentication Timeout (CRITICAL!)

**Symptoms**:
- "Still waiting..." messages keep printing
- "ERROR: Authentication timeout after 30 seconds"
- `onAuthenticationReturn()` callback NEVER fires

**Root Cause**: 99% of the time, this is a **missing Windows message loop**, NOT a JWT token issue!

**Checklist**:
- [ ] Added `PeekMessage()` loop during authentication wait
- [ ] Added `PeekMessage()` loop in main event loop
- [ ] Using `PM_REMOVE` flag with `PeekMessage()`
- [ ] Calling `TranslateMessage()` and `DispatchMessage()` for each message

**Fix**: See [Windows Message Loop Guide](windows-message-loop.md) for complete solution.

**Quick test**: Add this minimal message loop:
```cpp
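// Requires <windows.h>, <chrono>, and <thread>.
// Diagnostic only: there is no timeout, so this spins until g_authenticated is set.
while (!g_authenticated) {
    MSG msg;
    // Drain the queue so pending SDK callbacks get dispatched
    while (PeekMessage(&msg, NULL, 0, 0, PM_REMOVE)) {
        TranslateMessage(&msg);
        DispatchMessage(&msg);
    }
    std::this_thread::sleep_for(std::chrono::milliseconds(100));
}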
```

If `onAuthenticationReturn()` suddenly fires, you confirmed the issue was the message loop.
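
Outside a quick test, the wait should give up eventually. One way to sketch a bounded version is below; `WaitWithPump` and its parameters are hypothetical, and `pumpMessages` is assumed to wrap the inner `PeekMessage()` loop.

```cpp
#include <chrono>
#include <functional>
#include <thread>

// HYPOTHETICAL helper: pumps messages until isDone() is true or the timeout expires.
// ASSUMPTION: pumpMessages drains the queue (PeekMessage/Translate/Dispatch).
bool WaitWithPump(const std::function<bool()>& isDone,
                  const std::function<void()>& pumpMessages,
                  std::chrono::milliseconds timeout,
                  std::chrono::milliseconds interval = std::chrono::milliseconds(100)) {
    // steady_clock is unaffected by system clock adjustments
    const auto deadline = std::chrono::steady_clock::now() + timeout;
    while (std::chrono::steady_clock::now() < deadline) {
        pumpMessages();  // Callbacks run inside this call
        if (isDone()) {
            return true;
        }
        std::this_thread::sleep_for(interval);
    }
    return false;  // Timed out
}
```

Have `isDone` report "the callback fired" rather than "authentication succeeded", so that a failure code ends the wait instead of looking like a timeout.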

---

### ✅ Authentication Fails with Error Code

**Symptoms**:
- `onAuthenticationReturn()` fires but with non-success code
- "Authentication failed: [error code]"

**Authentication Error Codes**:

| Code | Enum Value | Meaning | Solution |
|------|------------|---------|----------|
| 0 | `AUTHRET_SUCCESS` | ✅ Success | N/A |
| 1 | `AUTHRET_KEYORSECRETEMPTY` | JWT token or app secret is empty | Verify JWT token string is not empty |
| 2 | `AUTHRET_JWTTOKENWRONG` | Invalid JWT token format or signature | Regenerate JWT token, verify app credentials |
| 3 | `AUTHRET_OVERTIME` | JWT token expired | Regenerate JWT with fresh timestamp |
| 4 | `AUTHRET_NETWORKISSUE` | Network connection problem | Check firewall, proxy settings, internet connection |
| 16 | `AUTHRET_CLIENT_INCOMPATIBLE` | SDK version incompatible with Zoom service | Update SDK to latest version |

**Checklist**:
- [ ] JWT token is correctly formatted (3 parts separated by dots)
- [ ] JWT token was generated within the last hour
- [ ] App credentials (SDK Key/Secret) match JWT token generation
- [ ] System clock is accurate (JWT validation is time-sensitive)
- [ ] Not behind a firewall blocking Zoom domains (*.zoom.us, *.zoomgov.com)
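
The format and timing checks above can be run locally before calling `SDKAuth()`. In this sketch both helpers are hypothetical, the claim values are assumed to be already decoded as Unix timestamps in seconds, and the signature is not verified.

```cpp
#include <cctype>
#include <cstddef>
#include <cstdint>
#include <string>

// HYPOTHETICAL helper: checks for 3 non-empty base64url parts separated by dots.
// Shape check only; it does not decode the token or verify the signature.
bool LooksLikeJwt(const std::string& token) {
    int parts = 1;
    std::size_t partLength = 0;
    for (unsigned char c : token) {
        if (c == '.') {
            if (partLength == 0) return false;  // Empty part
            ++parts;
            partLength = 0;
        } else if (std::isalnum(c) || c == '-' || c == '_') {
            ++partLength;
        } else {
            return false;  // Stray whitespace, quotes, or newline
        }
    }
    return parts == 3 && partLength > 0;
}

// HYPOTHETICAL helper. ASSUMPTION: all values are Unix timestamps in seconds.
// A wrong system clock shows up here as now < iat or now >= exp.
bool IsWithinValidity(std::int64_t iat, std::int64_t exp, std::int64_t now) {
    return iat <= now && now < exp;
}
```

The character check also catches a trailing newline or quote picked up when the token is copied from a file or terminal.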

**How to regenerate JWT token**:
```javascript
// Node.js example
const jwt = require('jsonwebtoken');
const token = jwt.sign(
  { 
    appKey: 'YOUR_SDK_KEY',
    iat: Math.floor(Date.now() / 1000),
    exp: Math.floor(Date.now() / 1000) + 7200,  // 2 hours
    tokenExp: Math.floor(Date.now() / 1000) + 7200
  },
  'YOUR_SDK_SECRET'
);
```

---

### ✅ Meeting Join Fails

**Symptoms**:
- `onMeetingStatusChanged()` fires with `MEETING_STATUS_FAILED`
- "Join meeting failed: [error code]"

**Meeting Error Codes**:

| Code | Enum Value | Meaning | Solution |
|------|------------|---------|----------|
| 0 | `MEETING_SUCCESS` | ✅ Success | N/A |
| 1 | `MEETING_FAIL_NETWORK_ERR` | Network error | Check internet connection |
| 2 | `MEETING_FAIL_RECONNECT_ERR` | Reconnection failed | Retry joining |
| 3 | `MEETING_FAIL_MMR_ERR` | Multi-media router error | Contact Zoom support |
| 4 | `MEETING_FAIL_PASSWORD_ERR` | Wrong meeting password | Verify password |
| 5 | `MEETING_FAIL_SESSION_ERR` | Invalid meeting session | Verify meeting number |
| 6 | `MEETING_FAIL_MEETING_OVER` | Meeting has ended | Join a different meeting |
| 7 | `MEETING_FAIL_MEETING_NOT_START` | Meeting hasn't started | Wait for host to start |
| 8 | `MEETING_FAIL_MEETING_NOT_EXIST` | Invalid meeting number | Verify meeting number |
| 9 | `MEETING_FAIL_MEETING_USER_FULL` | Meeting at capacity | Wait for slot or use livestream |
| 10 | `MEETING_FAIL_CLIENT_INCOMPATIBLE` | SDK version incompatible | Update SDK |

**Checklist**:
- [ ] Meeting number is correct (10-11 digits)
- [ ] Meeting password is correct (if required)
- [ ] Authenticated successfully before joining
- [ ] Meeting is currently active (host has started it)
- [ ] Meeting hasn't reached capacity
- [ ] Using `SDK_UT_WITHOUT_LOGIN` user type for JWT auth

**Fix for common issues**:
```cpp
// Correct join pattern
JoinParam joinParam;
joinParam.userType = SDK_UT_WITHOUT_LOGIN;  // REQUIRED for JWT auth

JoinParam4WithoutLogin withoutLoginParam;
withoutLoginParam.meetingNumber = 1234567890;  // Your meeting number
withoutLoginParam.userName = L"Bot User";
withoutLoginParam.psw = L"meeting_password";  // Empty if no password
withoutLoginParam.vanityID = nullptr;
withoutLoginParam.customer_key = nullptr;
withoutLoginParam.webinarToken = nullptr;
withoutLoginParam.isVideoOff = false;
withoutLoginParam.isAudioOff = false;

joinParam.param.withoutloginuserJoin = withoutLoginParam;
meetingService->Join(joinParam);
```
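
Meeting numbers are often pasted with spaces or dashes, and an 11-digit number does not fit in 32 bits. A minimal sketch of validating the 10-11 digit rule before joining; `ParseMeetingNumber` is a hypothetical helper, and accepting spaces and dashes as separators is an assumption.

```cpp
#include <cctype>
#include <cstdint>
#include <string>

// HYPOTHETICAL helper: writes the number to `out` and returns true if the input
// contains 10 or 11 digits.
// ASSUMPTION: spaces and dashes are the only allowed separators.
bool ParseMeetingNumber(const std::string& input, std::uint64_t& out) {
    std::uint64_t value = 0;  // 64-bit: 11 digits overflow a 32-bit integer
    int digits = 0;
    for (unsigned char c : input) {
        if (c == ' ' || c == '-') continue;
        if (!std::isdigit(c)) return false;
        if (++digits > 11) return false;  // Too long
        value = value * 10 + static_cast<std::uint64_t>(c - '0');
    }
    if (digits < 10) return false;  // Too short
    out = value;
    return true;
}
```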

---

### ✅ Callbacks Not Firing

**Symptoms**:
- `SetEvent()` called but callbacks never execute
- Authentication/meeting status changes but no output

**Checklist**:
- [ ] Windows message loop is running (see Authentication Timeout above)
- [ ] Event listener pointer is valid (not deleted prematurely)
- [ ] Event listener is set BEFORE calling SDK methods
- [ ] Using `new` to allocate listener (SDK manages lifecycle)

**Fix**:
```cpp
// CORRECT: Set listener before SDK actions
AuthServiceEventListener* authListener = new AuthServiceEventListener(&OnAuthComplete);
authService->SetEvent(authListener);
authService->SDKAuth(authContext);  // Now callbacks will work

// WRONG: Set listener after
authService->SDKAuth(authContext);
authService->SetEvent(authListener);  // Too late!
```
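
One way to keep the listener pointer valid is to allocate it with `new` and leave its lifecycle to the service, as the checklist above says. Every type in this sketch is hypothetical; `FakeService` only imitates the pattern of taking a listener pointer and calling it later from the message loop.

```cpp
#include <memory>

// HYPOTHETICAL listener interface and implementation.
struct IListener {
    virtual ~IListener() = default;
    virtual void onDone(int code) = 0;
};

struct RecordingListener : IListener {
    int lastCode = -1;
    void onDone(int code) override { lastCode = code; }
};

// HYPOTHETICAL service. It manages the listener's lifecycle.
class FakeService {
public:
    void SetEvent(IListener* listener) { listener_.reset(listener); }
    void Start() { pending_ = true; }  // Result is deferred
    void Pump() {                      // Stands in for the message loop
        if (pending_ && listener_) listener_->onDone(0);
        pending_ = false;
    }

private:
    std::unique_ptr<IListener> listener_;
    bool pending_ = false;
};

class Session {
public:
    Session() : listener_(new RecordingListener()) {
        service_.SetEvent(listener_);  // Register before any action
    }
    void Start() { service_.Start(); }
    void Pump() { service_.Pump(); }
    int LastCode() const { return listener_->lastCode; }

private:
    // Allocated with new and never deleted here; service_ manages its lifecycle.
    RecordingListener* listener_;
    FakeService service_;
};
```

`LastCode()` does not change after `Start()` alone; it updates only once `Pump()` runs, which mirrors why both the listener and the message loop are needed.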

---

## Video Capture Issues

### ✅ Raw Video Data Not Received

**Symptoms**:
- `onRawDataFrameReceived()` never fires
- `onRawDataStatusChanged()` fires but no frames

**Checklist**:
- [ ] Called `StartRawRecording()` after joining meeting
- [ ] Subscribed to video streams using `Subscribe(userId, Raw_Video_On)`
- [ ] Implemented `IZoomSDKRendererDelegate` interface correctly
- [ ] Created raw data helper: `CreateRawdataRenderer()`
- [ ] Set renderer delegate: `setRawDataResolution(...)` and `subscribe(...)`

**Fix**: See [Raw Video Capture Guide](../examples/raw-video-capture.md) for complete workflow.

**Quick test**:
```cpp
// After successfully joining meeting
IMeetingRecordingController* recordingCtrl = meetingService->GetMeetingRecordingController();
recordingCtrl->StartRawRecording();

IZoomSDKVideoSource* videoSource = rawDataHelper->GetRawdataVideoSourceHelper();
videoSource->subscribe(userId, Raw_Video_On);
```

---

### ✅ Video Data Format Issues

**Symptoms**:
- Receiving frames but video looks corrupted
- Wrong frame size or color

**Checklist**:
- [ ] Using YUV420 (I420) format, not RGB
- [ ] Buffer size is `width * height * 1.5` bytes (not `width * height * 3`)
- [ ] Y plane: `width * height` bytes
- [ ] U plane: `(width/2) * (height/2)` bytes
- [ ] V plane: `(width/2) * (height/2)` bytes
- [ ] Rotation is handled correctly (0°, 90°, 180°, 270°)
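
Rotation has to be applied to each plane separately, using that plane's own dimensions. A minimal sketch for 90°; `RotatePlane90` is a hypothetical helper, and both the clockwise direction and tightly packed rows (no stride padding) are assumptions to verify against your frames.

```cpp
#include <cstddef>
#include <cstdint>
#include <vector>

// HYPOTHETICAL helper: rotates one plane 90 degrees clockwise.
// The result is `height` pixels wide and `width` pixels tall.
// ASSUMPTION: src holds exactly width * height bytes with no row padding.
std::vector<std::uint8_t> RotatePlane90(const std::vector<std::uint8_t>& src,
                                        std::size_t width, std::size_t height) {
    std::vector<std::uint8_t> dst(src.size());
    for (std::size_t y = 0; y < height; ++y) {
        for (std::size_t x = 0; x < width; ++x) {
            // Source (x, y) lands in destination row x, column (height - 1 - y)
            dst[x * height + (height - 1 - y)] = src[y * width + x];
        }
    }
    return dst;
}
```

Call it with `width, height` for Y and `width/2, height/2` for U and V. Applying it twice or three times (swapping the dimensions each time) gives 180° and 270°.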

**YUV420 Layout**:
```
Width: 1920, Height: 1080
Total bytes: 1920 * 1080 * 1.5 = 3,110,400 bytes

Y plane: [0 to 2,073,599]       (1920 * 1080 bytes)
U plane: [2,073,600 to 2,592,639]  (960 * 540 bytes)
V plane: [2,592,640 to 3,110,399]  (960 * 540 bytes)
```
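
Computing the offsets in code avoids arithmetic slips. A minimal sketch, assuming even dimensions and one contiguous buffer with no row padding; `I420Layout` and `ComputeI420Layout` are hypothetical names.

```cpp
#include <cstddef>

// HYPOTHETICAL description of a packed I420 buffer (all values in bytes).
struct I420Layout {
    std::size_t ySize;       // Y plane starts at offset 0
    std::size_t chromaSize;  // Size of U, and also of V
    std::size_t uOffset;
    std::size_t vOffset;
    std::size_t total;
};

// ASSUMPTION: width and height are even and rows are not padded.
I420Layout ComputeI420Layout(std::size_t width, std::size_t height) {
    const std::size_t ySize = width * height;
    const std::size_t chromaSize = (width / 2) * (height / 2);
    return {ySize, chromaSize, ySize, ySize + chromaSize, ySize + 2 * chromaSize};
}
```

For 1920x1080, U starts at byte 2,073,600 and the total is 3,110,400 bytes.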

---

## Network & Firewall Issues

### ✅ SDK Network Requirements

**Symptoms**:
- `AUTHRET_NETWORKISSUE` error code
- `MEETING_FAIL_NETWORK_ERR` error code
- Timeouts during initialization

**Required Firewall Rules**:
- [ ] Allow outbound HTTPS (port 443) to `*.zoom.us`
- [ ] Allow outbound HTTPS (port 443) to `*.zoomgov.com` (for government)
- [ ] Allow UDP ports 8801-8810 for media
- [ ] Not behind a proxy requiring authentication (or proxy configured)

**How to test connectivity**:
```bash
# Test DNS resolution (replies may time out if ICMP is blocked; check that an IP address is shown)
ping zoom.us
ping us01web.zoom.us

# Test HTTPS connectivity
curl https://zoom.us
curl https://us01web.zoom.us
```

**Proxy configuration** (if required):
```cpp
InitParam initParam;
initParam.strWebDomain = L"https://zoom.us";
// Add proxy settings if needed
// initParam.proxy = ...; 
```

---

## General Debugging Tips

### Enable SDK Logging

```cpp
InitParam initParam;
initParam.enableLogByDefault = true;  // Enable logs
initParam.enableGenerateDump = true;   // Enable crash dumps
```

Log location: `%APPDATA%\Zoom\logs\` (typically `C:\Users\[username]\AppData\Roaming\Zoom\logs\`)

### Add Debug Output to Callbacks

```cpp
void AuthServiceEventListener::onAuthenticationReturn(AuthResult ret) {
    std::cout << "[DEBUG] onAuthenticationReturn called! Code: " << ret << std::endl;
    // Your logic here
}
```

### Use Windows Debugger

Set breakpoints in callback methods to verify they're being called:
- `onAuthenticationReturn()`
- `onMeetingStatusChanged()`

- If the breakpoints are never hit → message loop issue
- If the breakpoints are hit but the behavior is wrong → logic issue in your callback or parameters

### Verify SDK Version

Check `SDK/x64/version.txt`, or right-click `sdk.dll` → Properties → Details tab.

Different versions have different:
- Required callback methods
- Error codes
- API behavior

This guide is for **SDK v6.7.2.26830**.
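
A rough sketch for flagging a version mismatch at startup. Both helpers are hypothetical, and the exact text format of the version string is an assumption, so the parser simply collects the numeric groups.

```cpp
#include <cctype>
#include <string>
#include <vector>

// HYPOTHETICAL helper: extracts each run of digits, ignoring any other characters.
// ASSUMPTION: the text contains only the version's numeric groups.
std::vector<int> ParseVersion(const std::string& text) {
    std::vector<int> groups;
    bool inNumber = false;
    for (unsigned char c : text) {
        if (std::isdigit(c)) {
            if (!inNumber) groups.push_back(0);  // Start a new group
            groups.back() = groups.back() * 10 + (c - '0');
            inNumber = true;
        } else {
            inNumber = false;
        }
    }
    return groups;
}

// HYPOTHETICAL helper: compares against the version this guide targets.
bool MatchesGuideVersion(const std::string& text) {
    const std::vector<int> expected = {6, 7, 2, 26830};
    return ParseVersion(text) == expected;
}
```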

---

## "If You See X, Do Y" Quick Reference

| You See | Do This |
|---------|---------|
| `uint32_t` error | Add `#include <cstdint>` after `<windows.h>` |
| `AudioType` error | Include `meeting_audio_interface.h` before `meeting_participants_ctrl_interface.h` |
| `YUVRawDataI420` error | Include `zoom_sdk_raw_data_def.h` |
| Abstract class error | Implement ALL virtual methods (see [Interface Methods Guide](../references/interface-methods.md)) |
| Authentication timeout | Add Windows message loop (see [Message Loop Guide](windows-message-loop.md)) |
| `AUTHRET_JWTTOKENWRONG` | Regenerate JWT token with correct app credentials |
| `AUTHRET_OVERTIME` | JWT token expired, generate a fresh one |
| `MEETING_FAIL_PASSWORD_ERR` | Wrong meeting password or no password provided |
| `MEETING_FAIL_MEETING_NOT_EXIST` | Invalid meeting number, verify 10-11 digits |
| Callbacks not firing | Add Windows message loop, verify `SetEvent()` called first |
| No video frames | Call `StartRawRecording()` and `Subscribe()` after joining |

---

## Complete SDK Error Code Reference

This section provides comprehensive error code tables from official Zoom documentation.

### Global SDK Error Codes (SDKERR_*)

| Code | Name | Description |
|------|------|-------------|
| 0 | `SDKERR_SUCCESS` | Success |
| 1 | `SDKERR_NO_IMPL` | This feature is currently not available |
| 2 | `SDKERR_WRONG_USEAGE` | Incorrect usage of the feature |
| 3 | `SDKERR_INVALID_PARAMETER` | Wrong parameter |
| 4 | `SDKERR_MODULE_LOAD_FAILED` | Loading module failed |
| 5 | `SDKERR_MEMORY_FAILED` | No memory allocated |
| 6 | `SDKERR_SERVICE_FAILED` | Internal service error |
| 7 | `SDKERR_UNINITIALIZE` | SDK is not initialized before use |
| 8 | `SDKERR_UNAUTHENTICATION` | SDK is not authorized before use |
| 9 | `SDKERR_NORECORDINGINPROCESS` | No recording is in progress |
| 10 | `SDKERR_TRANSCODER_NOFOUND` | Transcoder module is not found |
| 11 | `SDKERR_VIDEO_NOTREADY` | The video service is not ready |
| 12 | `SDKERR_NO_PERMISSION` | No permission |
| 13 | `SDKERR_UNKNOWN` | Unknown error |
| 14 | `SDKERR_OTHER_SDK_INSTANCE_RUNNING` | Another SDK instance is in progress |
| 15 | `SDKERR_INTERNAL_ERROR` | SDK internal error |
| 16 | `SDKERR_NO_AUDIODEVICE_ISFOUND` | No audio device is found |
| 17 | `SDKERR_NO_VIDEODEVICE_ISFOUND` | No video device is found |
| 18 | `SDKERR_TOO_FREQUENT_CALL` | API calls too frequent |
| 19 | `SDKERR_FAIL_ASSIGN_USER_PRIVILEGE` | User cannot be assigned the new privilege |
| 20 | `SDKERR_MEETING_DONT_SUPPORT_FEATURE` | The current meeting does not support the requested feature |
| 21 | `SDKERR_MEETING_NOT_SHARE_SENDER` | The current user is not the presenter |
| 22 | `SDKERR_MEETING_YOU_HAVE_NO_SHARE` | There is no sharing |
| 23 | `SDKERR_MEETING_VIEWTYPE_PARAMETER_IS_WRONG` | Incorrect `ViewType` parameters |
| 24 | `SDKERR_MEETING_ANNOTATION_IS_OFF` | Annotation is disabled |
| 25 | `SDKERR_SETTING_OS_DONT_SUPPORT` | Current OS doesn't support the setting |
| 26 | `SDKERR_EMAIL_LOGIN_IS_DISABLED` | Email login is disabled |
| 27 | `SDKERR_HARDWARE_NOT_MEET_FOR_VB` | Computer doesn't meet minimum requirements for virtual background |
| 28 | `SDKERR_NEED_USER_CONFIRM_RECORD_DISCLAIMER` | Need to process recording disclaimer |
| 29 | `SDKERR_NO_SHARE_DATA` | There is no raw data from sharing |
| 30 | `SDKERR_SHARE_CANNOT_SUBSCRIBE_MYSELF` | Cannot subscribe to my own stream |
| 31 | `SDKERR_NOT_IN_MEETING` | Not in the meeting |

### Authentication Error Codes (AUTHRET_*)

| Code | Name | Description | Solution |
|------|------|-------------|----------|
| 0 | `AUTHRET_SUCCESS` | Authentication success | N/A |
| 1 | `AUTHRET_KEYORSECRETEMPTY` | SDK key or secret is empty | Verify JWT token string is not empty |
| 2 | `AUTHRET_KEYORSECRETWRONG` | SDK key or secret is incorrect | Check app credentials match |
| 3 | `AUTHRET_ACCOUNTNOTSUPPORT` | Account does not support SDK | Verify account has SDK access |
| 4 | `AUTHRET_ACCOUNTNOTENABLESDK` | Account does not have SDK enabled | Enable SDK for account |
| 5 | `AUTHRET_UNKNOWN` | Unknown error | Check logs |
| 6 | `AUTHRET_SERVICE_BUSY` | Service is busy | Retry later |
| 7 | `AUTHRET_NONE` | Initial status | N/A |
| 8 | `AUTHRET_OVERTIME` | Timeout | Check network, retry |
| 9 | `AUTHRET_NETWORKISSUE` | Network issues | Check firewall/proxy |
| 10 | `AUTHRET_CLIENT_INCOMPATIBLE` | Account does not support this SDK version | Update SDK |
| 11 | `AUTHRET_JWTTOKENWRONG` | JWT token is wrong | Regenerate JWT with correct credentials |
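
The table above can be turned into readable log output. In this sketch both helpers are hypothetical, the numeric values are copied from the table (they may differ in other SDK versions), and only the two codes whose solution says to retry are treated as retryable.

```cpp
#include <string>

// HYPOTHETICAL helper: maps a numeric AuthResult to its name.
// ASSUMPTION: values match the table; prefer the SDK enum in real code.
std::string AuthResultName(int code) {
    static const char* const kNames[] = {
        "AUTHRET_SUCCESS",             "AUTHRET_KEYORSECRETEMPTY",
        "AUTHRET_KEYORSECRETWRONG",    "AUTHRET_ACCOUNTNOTSUPPORT",
        "AUTHRET_ACCOUNTNOTENABLESDK", "AUTHRET_UNKNOWN",
        "AUTHRET_SERVICE_BUSY",        "AUTHRET_NONE",
        "AUTHRET_OVERTIME",            "AUTHRET_NETWORKISSUE",
        "AUTHRET_CLIENT_INCOMPATIBLE", "AUTHRET_JWTTOKENWRONG",
    };
    const int count = static_cast<int>(sizeof(kNames) / sizeof(kNames[0]));
    if (code < 0 || code >= count) {
        return "unlisted code " + std::to_string(code);
    }
    return kNames[code];
}

// HYPOTHETICAL helper: true for AUTHRET_SERVICE_BUSY (6) and AUTHRET_OVERTIME (8).
bool IsRetryableAuthResult(int code) {
    return code == 6 || code == 8;
}
```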

### Login Error Codes (LoginFail_*)

| Code | Name | Description |
|------|------|-------------|
| 0 | `LoginFail_None` | Initial status |
| 1 | `LoginFail_EmailLoginDisable` | Email login is disabled |
| 2 | `LoginFail_UserNotExist` | User does not exist |
| 3 | `LoginFail_WrongPassword` | Incorrect password |
| 4 | `LoginFail_AccountLocked` | Account is locked |
| 5 | `LoginFail_SDKNeedUpdate` | SDK version is unsupported |
| 6 | `LoginFail_TooManyFailedAttempts` | Too many failed attempts |
| 7 | `LoginFail_SMSCodeError` | SMS verification code error |
| 8 | `LoginFail_SMSCodeExpired` | SMS verification code expired |
| 9 | `LoginFail_PhoneNumberFormatInValid` | Phone number format invalid |
| 10 | `LoginFail_LoginTokenInvalid` | Login token is invalid |
| 11 | `LoginFail_UserDisagreeLoginDisclaimer` | User declined the login disclaimer |
| 12 | `LoginFail_Mfa_Required` | MFA is required |
| 13 | `LoginFail_Need_Bitrthday_ask` | Need to provide DOB information |
| 100 | `LoginFail_OtherIssue` | Other issue |

### Breakout Room Error Codes (BOControllerError_*)

| Code | Name | Description |
|------|------|-------------|
| 0 | `BOControllerError_NULL_POINTER` | BO controller is null, SDK not initialized |
| 1 | `BOControllerError_WRONG_CURRENT_STATUS` | Incorrect current status |
| 2 | `BOControllerError_TOKEN_NOT_READY` | Token is not ready |
| 3 | `BOControllerError_NO_PRIVILEGE` | No privilege |
| 4 | `BOControllerError_BO_LIST_IS_UPLOADING` | BO list is uploading |
| 5 | `BOControllerError_UPLOAD_FAIL` | BO list upload failed |
| 6 | `BOControllerError_NO_ONE_HAS_BEEN_ASSIGNED` | No user assigned to BO |
| 100 | `BOControllerError_UNKNOWN` | Unknown error |

### Phone Error Codes (PhoneFailedReason_*)

| Code | Name | Description |
|------|------|-------------|
| 0 | `PhoneFailedReason_None` | Initial status |
| 1 | `PhoneFailedReason_Busy` | Telephone service is busy |
| 2 | `PhoneFailedReason_Not_Available` | Service not available |
| 3 | `PhoneFailedReason_User_Hangup` | User hung up |
| 4 | `PhoneFailedReason_Other_Fail` | Other failure |
| 5 | `PhoneFailedReason_No_Answer` | No answer |
| 6 | `PhoneFailedReason_Block_No_Host` | Call-out blocked before host joins |
| 7 | `PhoneFailedReason_Block_High_Rate` | Blocked due to high cost |
| 8 | `PhoneFailedReason_Block_Too_Frequent` | Blocked due to high frequency |

### OBF/Anonymous Join Error Codes (2026 Enforcement)

**Important Dates**:
- **February 7, 2026**: OBF tokens must be valid (well-formed, not expired)
- **March 2, 2026**: Anonymous joins no longer allowed - must provide valid OBF/ZAK token

| Code | Name | Description |
|------|------|-------------|
| 503 | `MEETING_FAIL_USER_LEVEL_TOKEN_NOT_HAVE_HOST_ZAK_OBF` | To access raw data with privilege token, must also provide OBF token authorized by host |
| 504 | `MEETING_FAIL_APP_CAN_NOT_ANONYMOUS_JOIN_MEETING` | Anonymous joins not allowed. Provide ZAK or OBF token |
| 6603 | `RESULT_UNKNOWN_ERROR` | Account is blocking your Meeting SDK application |

### General Network/Server Error Codes

| Code | Description | Solution |
|------|-------------|----------|
| 5 | Failed to create data connection | Check network connection |
| 15 | Failed to send create meeting command | Check HTTP request configuration |
| 1002 | Wrong user password | Check password |
| 1019 | Web login locked after 6 failed attempts | Contact support to reactivate |
| 3023 | SDK authentication failure: invalid SDK key/secret | Check credentials |
| 3024 | Account does not support using SDK | Verify license type |
| 4502 | Invalid recurring meeting - no meeting occurrence | Verify meeting recurrence |
| 5003 | No response from server in 30 seconds | Retry later |
| 5004 | DNS resolve failure | Check network adaptor |
| 102006 | Conference does not exist | Verify meeting number |
| 102011 | Client version lower than minimum required | Download latest SDK |
| 102012 | Client version higher than maximum allowed | Download latest SDK |
| 102014 | Conference token expired | Get new token |
| 103008 | Server is too busy | Retry later |
| 103024 | Account does not support requested feature | Verify account features |
| 103025 | Account does not support call out | Verify call out feature |
| 103037 | Too many pending requests | Reduce request frequency |
| 103039 | Account is in blacklist | Contact support |
| 102004/103001 | Conference already exists | Use different meeting number |
| 102010/103006 | Attendee limit reached | Contact sales for more attendees |
| 102015/103011 | Conference is locked | Contact host to unlock |
| 102016/103014 | Account restricted | Contact support |

---

## File Signing Error (105035)

**Symptom**: Error Code `105035` when running the SDK

**Root Cause**: Re-signing or adding new signatures to protected SDK files

**Protected Files (DO NOT re-sign)**:
- `CptControl.exe`
- `CptHost.exe`
- `CptInstall.exe`
- `CptService.exe`
- `CptShare.dll`
- `zzhost.dll`
- `zzplugin.dll`
- `aomhost64.exe`

**Solution**: Skip signing these files during your build/deployment process. If error persists without re-signing, visit the [Zoom Developer Forum](https://devforum.zoom.us/).
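
If a packaging tool decides which files to sign, the exclusion can be sketched as a filter. `IsSafeToSign` is a hypothetical helper; the file names come from the list above, and matching ignores case because Windows file names are normally case-insensitive.

```cpp
#include <cctype>
#include <set>
#include <string>

// HYPOTHETICAL helper: returns false for SDK files that must not be re-signed.
bool IsSafeToSign(const std::string& path) {
    static const std::set<std::string> kProtected = {
        "cptcontrol.exe", "cpthost.exe", "cptinstall.exe", "cptservice.exe",
        "cptshare.dll",   "zzhost.dll",  "zzplugin.dll",   "aomhost64.exe",
    };
    // Keep only the file name (accept both path separators)
    const std::string::size_type slash = path.find_last_of("\\/");
    std::string name = (slash == std::string::npos) ? path : path.substr(slash + 1);
    // Lowercase for a case-insensitive lookup
    for (char& c : name) {
        c = static_cast<char>(std::tolower(static_cast<unsigned char>(c)));
    }
    return kProtected.count(name) == 0;
}
```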

---

## Still Having Issues?

1. **Check SDK logs**: `%APPDATA%\Zoom\logs\`
2. **Enable debug output**: Add `std::cout` to all callbacks
3. **Verify SDK version**: Different versions have different requirements
4. **Review working example**: See complete working code in [Authentication Pattern](../examples/authentication-pattern.md)
5. **Check Zoom Developer Forums**: https://devforum.zoom.us/

---

## Related Documentation

- [Windows Message Loop](windows-message-loop.md) - Why callbacks don't fire
- [Build Errors Guide](build-errors.md) - Header dependency issues
- [Interface Methods Guide](../references/interface-methods.md) - Required virtual methods
- [Authentication Pattern](../examples/authentication-pattern.md) - Complete working auth code

---

**Last Updated**: Based on Zoom Windows Meeting SDK v6.7.2.26830
