# Windows Message Loop Requirement

## Critical Issue: SDK Callbacks Not Firing

### The Problem

**Symptom**: Authentication times out and callbacks never execute.
```
[AUTH] Calling SDKAuth...
[AUTH] Waiting for callback...
[Still waiting after 30 seconds...]
ERROR: Authentication timeout
```

**Root Cause**: The Zoom Windows SDK uses the **Windows message pump** to dispatch callbacks. If the application never retrieves and dispatches Windows messages, callbacks are queued but never delivered.

---

## Why This Happens

The SDK uses COM/Windows messaging for asynchronous operations:

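1. **SDK Receives Response**: An SDK thread gets the reply from the Zoom servers
2. **SDK Posts Message**: The message goes into an application thread's message queue (Windows queues are per thread)
3. **Application Retrieves Message**: Via `GetMessage()` or `PeekMessage()`
4. **Application Dispatches Message**: `DispatchMessage()` delivers it, and the callback finally runs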

**Without message processing**: Messages queue up → Never dispatched → Callbacks never fire → Timeout
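
The four steps above can be modeled without Win32 or the SDK. This is a minimal sketch, assuming each posted message carries one callback; `FakeMessageQueue` and `SimulateAuth` are hypothetical names, not SDK APIs, and the post happens inline instead of on an SDK thread to keep the result deterministic.

```cpp
#include <deque>
#include <functional>
#include <utility>

// Hypothetical stand-in for a thread's Windows message queue (not an SDK type).
class FakeMessageQueue {
public:
    // Step 2: posting only stores the callback; it does not run it.
    void Post(std::function<void()> callback) {
        queue_.push_back(std::move(callback));
    }

    // Steps 3 and 4: retrieve every pending message and dispatch it.
    int Pump() {
        int dispatched = 0;
        while (!queue_.empty()) {
            std::function<void()> callback = std::move(queue_.front());
            queue_.pop_front();
            callback();
            ++dispatched;
        }
        return dispatched;
    }

private:
    std::deque<std::function<void()>> queue_;
};

// Hypothetical auth flow: the reply has arrived, but is the callback delivered?
bool SimulateAuth(bool pumpMessages) {
    FakeMessageQueue queue;
    bool authenticated = false;
    queue.Post([&authenticated] { authenticated = true; });
    if (pumpMessages) {
        queue.Pump();
    }
    return authenticated;
}
```

`SimulateAuth(false)` returns `false` even though the reply was posted; `SimulateAuth(true)` returns `true`. The only difference is whether the queue was pumped.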

---

## The Solution

### Pattern 1: Non-Blocking with PeekMessage() (Recommended)

Use when you need to check conditions or implement timeouts:

```cpp
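#include <windows.h>
#include <chrono>
#include <thread>

extern bool g_authenticated;  // Set by onAuthenticationReturn()
extern bool g_exit;           // Set when the application should shut down

bool WaitForAuthentication() {
    auto startTime = std::chrono::steady_clock::now();
    
    while (!g_authenticated && !g_exit) {
        // CRITICAL: Process Windows messages for SDK callbacks!
        MSG msg;
        while (PeekMessage(&msg, NULL, 0, 0, PM_REMOVE)) {
            // PM_REMOVE also removes WM_QUIT, so record it or the request is lost
            if (msg.message == WM_QUIT) {
                g_exit = true;
                break;
            }
            TranslateMessage(&msg);
            DispatchMessage(&msg);
        }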
        
        // Check timeout
        auto elapsed = std::chrono::duration_cast<std::chrono::seconds>(
            std::chrono::steady_clock::now() - startTime).count();
        if (elapsed >= 30) {
            return false; // Timeout
        }
        
        // Small sleep to avoid CPU spinning
        std::this_thread::sleep_for(std::chrono::milliseconds(100));
    }
    
    return g_authenticated;
}
```

### Pattern 2: Blocking with GetMessage()

Use for the main application loop:

```cpp
int main() {
    // ... initialize SDK, authenticate, join meeting ...
    
    // Main message loop
    MSG msg;
    while (GetMessage(&msg, nullptr, 0, 0)) {
        if (msg.message == WM_QUIT) {
            break;
        }
        TranslateMessage(&msg);
        DispatchMessage(&msg);
    }
    
    // Cleanup
    CleanUPSDK();
    return 0;
}
```

### Pattern 3: Hybrid Approach (Our Solution)

Combines non-blocking message processing with custom exit conditions:

```cpp
// During authentication wait
while (!g_authenticated && !g_exit) {
    MSG msg;
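    while (PeekMessage(&msg, NULL, 0, 0, PM_REMOVE)) {
        if (msg.message == WM_QUIT) {
            g_exit = true;  // Don't discard a quit request while waiting
            break;
        }
        TranslateMessage(&msg);
        DispatchMessage(&msg);
    }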
    std::this_thread::sleep_for(std::chrono::milliseconds(100));
}

// Main application loop
while (!g_exit) {
    MSG msg;
    while (PeekMessage(&msg, NULL, 0, 0, PM_REMOVE)) {
        if (msg.message == WM_QUIT) {
            g_exit = true;
            break;
        }
        TranslateMessage(&msg);
        DispatchMessage(&msg);
    }
    
    // Do other application work here (keep it short so messages aren't delayed)
    ProcessVideoFrames();
    
    std::this_thread::sleep_for(std::chrono::milliseconds(100));
}
```

---

## Common Mistakes

### ❌ Wrong: Just Sleeping

```cpp
// This will NEVER work - callbacks never dispatched!
while (!g_authenticated) {
    std::this_thread::sleep_for(std::chrono::seconds(1));
}
```

### ❌ Wrong: Using std::condition_variable Without Messages

```cpp
// Callbacks won't fire: wait() blocks the thread that must process messages!
std::unique_lock<std::mutex> lock(mutex);
cv.wait(lock, []{ return g_authenticated; });
```

### ✅ Correct: Message Loop with Condition Check

```cpp
while (!g_authenticated) {
    MSG msg;
    while (PeekMessage(&msg, NULL, 0, 0, PM_REMOVE)) {
        TranslateMessage(&msg);
        DispatchMessage(&msg);
    }
    std::this_thread::sleep_for(std::chrono::milliseconds(100));
}
```
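
If existing code already signals through a `std::condition_variable`, one option is to wait in short slices and pump messages between them. This is a minimal sketch; `WaitWithPump`, its `pump` parameter (a callable running the `PeekMessage()` loop), and the 10 ms slice are assumptions for illustration.

```cpp
#include <chrono>
#include <condition_variable>
#include <mutex>

// Hypothetical helper: alternates between pumping messages and short waits.
// Returns true if ready() became true before the timeout.
template <typename Predicate, typename Pump>
bool WaitWithPump(std::condition_variable& cv, std::mutex& mutex,
                  Predicate ready, Pump pump,
                  std::chrono::milliseconds timeout) {
    const auto deadline = std::chrono::steady_clock::now() + timeout;
    while (true) {
        // Pump without holding the mutex: callbacks may need to lock it.
        pump();

        std::unique_lock<std::mutex> lock(mutex);
        // Assumed 10 ms slice; returns at once if ready() is already true.
        if (cv.wait_for(lock, std::chrono::milliseconds(10), ready)) {
            return true;
        }
        if (std::chrono::steady_clock::now() >= deadline) {
            return false;
        }
    }
}
```

Pumping outside the lock matters: a callback dispatched on this thread that locked the same `std::mutex` while it was already held would be undefined behavior.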

---

## Where Message Processing Is Required

You MUST process Windows messages in these scenarios:

### 1. Authentication
```cpp
authService->SDKAuth(authContext);

// MUST process messages while waiting
while (!authenticated) {
    ProcessMessages();
}
```

### 2. Joining Meeting
```cpp
meetingService->Join(joinParam);

// MUST process messages while waiting
while (meetingStatus != IN_MEETING) {
    ProcessMessages();
}
```

### 3. Main Application Loop
```cpp
// MUST continuously process messages
while (!exit) {
    ProcessMessages();
}
```

### 4. Waiting for Any SDK Callback
Any time you're waiting for:
- `onAuthenticationReturn()`
- `onMeetingStatusChanged()`
- `onRawDataFrameReceived()`
- Any other SDK callback

You MUST be processing Windows messages!
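
All four scenarios share one shape, so they can share one helper. This is a minimal sketch of one possible `ProcessMessages()` plus a generic wait; the `bool` return value, `WaitUntil`, and `WaitResult` are assumptions for illustration, not SDK APIs.

```cpp
#include <chrono>
#include <thread>

#ifdef _WIN32
#include <windows.h>

// One possible definition: drains the calling thread's queue.
// Returns false if WM_QUIT was seen (assumed convention).
inline bool ProcessMessages() {
    MSG msg;
    while (PeekMessage(&msg, nullptr, 0, 0, PM_REMOVE)) {
        if (msg.message == WM_QUIT) {
            // Re-post so an outer message loop also sees the quit request.
            PostQuitMessage(static_cast<int>(msg.wParam));
            return false;
        }
        TranslateMessage(&msg);
        DispatchMessage(&msg);
    }
    return true;
}
#endif

// Hypothetical result type: tells the caller why the wait ended.
enum class WaitResult { Ready, TimedOut, Quit };

// Hypothetical helper: pumps messages until ready(), timeout, or quit.
template <typename Predicate, typename Pump>
WaitResult WaitUntil(Predicate ready, Pump pump,
                     std::chrono::milliseconds timeout,
                     std::chrono::milliseconds pollInterval =
                         std::chrono::milliseconds(100)) {
    const auto deadline = std::chrono::steady_clock::now() + timeout;
    while (true) {
        if (!pump()) {
            return WaitResult::Quit;
        }
        if (ready()) {
            return WaitResult::Ready;
        }
        if (std::chrono::steady_clock::now() >= deadline) {
            return WaitResult::TimedOut;
        }
        std::this_thread::sleep_for(pollInterval);  // Avoid CPU spinning
    }
}
```

The authentication wait then becomes `WaitUntil([] { return g_authenticated; }, ProcessMessages, std::chrono::seconds(30))`. Passing the pump as a parameter also lets the wait logic be tested without Windows.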

---

## Debugging Tips

### How to Tell if the Message Loop Is Missing

**Symptoms**:
- Callbacks never fire
- Timeouts after 10-30 seconds
- No error messages from the SDK
- Debug output shows "waiting..." but nothing happens

**Quick Test**:
Add logging in your callback:
```cpp
void onAuthenticationReturn(AuthResult ret) {
    std::cout << "CALLBACK FIRED!" << std::endl;  // Does this ever print?
}
```

If you never see "CALLBACK FIRED!", you're not processing messages.
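
Because Windows message queues are per thread, a loop running on the wrong thread looks the same as no loop at all. This minimal sketch separates those cases by checking whether the loop runs on the same thread that calls SDK methods; `PumpProbe` and `Diagnosis` are hypothetical names.

```cpp
#include <atomic>
#include <thread>

// Hypothetical diagnosis codes for a missing callback.
enum class Diagnosis { CallbackFired, NoPump, WrongThread, NoCallback };

// Hypothetical debugging aid (not an SDK type).
class PumpProbe {
public:
    // owner is the thread that calls SDK methods.
    explicit PumpProbe(std::thread::id owner) : owner_(owner) {}

    // Call once per pass through your message loop.
    void OnPump() {
        ++pumps_;
        if (std::this_thread::get_id() == owner_) {
            ++ownerPumps_;
        }
    }

    // Call from inside the SDK callback under test.
    void OnCallback() { ++callbacks_; }

    Diagnosis Report() const {
        if (callbacks_ > 0) return Diagnosis::CallbackFired;
        if (pumps_ == 0) return Diagnosis::NoPump;
        if (ownerPumps_ == 0) return Diagnosis::WrongThread;
        return Diagnosis::NoCallback;  // Loop ran on the owner thread; look elsewhere
    }

private:
    std::thread::id owner_;
    std::atomic<int> pumps_{0};
    std::atomic<int> ownerPumps_{0};
    std::atomic<int> callbacks_{0};
};
```

Construct it with `std::this_thread::get_id()` on the thread that calls SDK methods, then check `Report()` when a wait times out.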

### Debug Helper Function

```cpp
void ProcessMessagesWithDebug() {
    MSG msg;
    int messageCount = 0;
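    while (PeekMessage(&msg, NULL, 0, 0, PM_REMOVE)) {
        if (msg.message == WM_QUIT) {
            // Re-post so the main loop still sees the quit request
            PostQuitMessage(static_cast<int>(msg.wParam));
            break;
        }
        messageCount++;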
        TranslateMessage(&msg);
        DispatchMessage(&msg);
    }
    if (messageCount > 0) {
        std::cout << "Processed " << messageCount << " messages" << std::endl;
    }
}
```

---

## PeekMessage vs GetMessage

| Feature | PeekMessage | GetMessage |
|---------|-------------|------------|
| **Blocking** | No | Yes |
| **When queue is empty** | Returns 0 immediately | Waits for a message |
| **Good for** | Timeouts, condition checks | Main message loop |
| **CPU usage** | Can spin (add a sleep) | Idle while waiting |
| **Flexibility** | High | Low |

### When to Use Each

**PeekMessage**:
- When waiting for SDK callbacks with a timeout
- When you need to check other conditions
- When interleaving message processing with other work

**GetMessage**:
- Main application message loop
- When you want efficient CPU usage
- Standard Windows application pattern
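
A middle ground between the two is to drain the queue with `PeekMessage()` and replace the fixed sleep with the Win32 call `MsgWaitForMultipleObjectsEx()`, which blocks until input arrives or a timeout expires. This is a minimal sketch of that swapped-in technique; `RemainingMs` and `WaitForCondition` are hypothetical names.

```cpp
#include <chrono>
#include <cstdint>

using Clock = std::chrono::steady_clock;

// Hypothetical helper: whole milliseconds left, capped below INFINITE (0xFFFFFFFF).
inline std::uint32_t RemainingMs(Clock::time_point now, Clock::time_point deadline) {
    if (now >= deadline) {
        return 0;
    }
    const long long ms =
        std::chrono::duration_cast<std::chrono::milliseconds>(deadline - now).count();
    const long long cap = 0xFFFFFFFELL;
    return static_cast<std::uint32_t>(ms > cap ? cap : ms);
}

#ifdef _WIN32
#include <windows.h>

// Hypothetical helper: true if ready() became true before timeout or quit.
template <typename Predicate>
bool WaitForCondition(Predicate ready, std::chrono::milliseconds timeout) {
    const auto deadline = Clock::now() + timeout;
    while (true) {
        MSG msg;
        while (PeekMessage(&msg, nullptr, 0, 0, PM_REMOVE)) {
            if (msg.message == WM_QUIT) {
                PostQuitMessage(static_cast<int>(msg.wParam));  // Preserve quit
                return false;
            }
            TranslateMessage(&msg);
            DispatchMessage(&msg);
        }
        if (ready()) {
            return true;
        }
        const std::uint32_t remaining = RemainingMs(Clock::now(), deadline);
        if (remaining == 0) {
            return false;
        }
        // Sleep until any message is available or the time runs out.
        MsgWaitForMultipleObjectsEx(0, nullptr, remaining, QS_ALLINPUT,
                                    MWMO_INPUTAVAILABLE);
    }
}
#endif
```

This wakes only on messages, so it assumes the condition is changed by a dispatched callback; a flag set from another thread would go unnoticed until the next message or the timeout.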

---

## Complete Example

```cpp
#include <windows.h>
#include <zoom_sdk.h>
#include <auth_service_interface.h>
#include <iostream>
#include <chrono>
#include <thread>

using namespace ZOOM_SDK_NAMESPACE;

bool g_authenticated = false;
bool g_exit = false;

class MyAuthListener : public IAuthServiceEvent {
public:
    void onAuthenticationReturn(AuthResult ret) override {
        std::cout << "Auth callback received!" << std::endl;
        if (ret == AUTHRET_SUCCESS) {
            g_authenticated = true;
        } else {
            g_exit = true;  // Stop waiting: the callback reported a failure
        }
    }
    // ... other required methods ...
};

bool AuthenticateWithMessageLoop(IAuthService* authService, const wchar_t* jwt) {
    authService->SetEvent(new MyAuthListener());
    
    AuthContext context;
    context.jwt_token = jwt;
    
    if (authService->SDKAuth(context) != SDKERR_SUCCESS) {
        return false;
    }
    
    // Wait for callback with message processing
    auto startTime = std::chrono::steady_clock::now();
    while (!g_authenticated && !g_exit) {
        // Process Windows messages - CRITICAL!
        MSG msg;
        while (PeekMessage(&msg, NULL, 0, 0, PM_REMOVE)) {
            if (msg.message == WM_QUIT) {
                g_exit = true;
                break;
            }
            TranslateMessage(&msg);
            DispatchMessage(&msg);
        }
        
        // Check timeout (30 seconds)
        auto elapsed = std::chrono::duration_cast<std::chrono::seconds>(
            std::chrono::steady_clock::now() - startTime).count();
        if (elapsed >= 30) {
            std::cerr << "Authentication timeout" << std::endl;
            return false;
        }
        
        // Small sleep to avoid CPU spinning
        std::this_thread::sleep_for(std::chrono::milliseconds(100));
    }
    
    return g_authenticated;
}

int main() {
    // Initialize SDK
    InitParam initParam;
    initParam.strWebDomain = L"https://zoom.us";
    InitSDK(initParam);
    
    // Create auth service
    IAuthService* authService = nullptr;
    CreateAuthService(&authService);
    
    // Authenticate with message loop
    if (!AuthenticateWithMessageLoop(authService, L"your-jwt-token")) {
        std::cerr << "Authentication failed" << std::endl;
        return 1;
    }
    
    std::cout << "Authenticated successfully!" << std::endl;
    
    // Main application loop with message processing
    while (!g_exit) {
        MSG msg;
        while (PeekMessage(&msg, NULL, 0, 0, PM_REMOVE)) {
            if (msg.message == WM_QUIT) {
                g_exit = true;
                break;
            }
            TranslateMessage(&msg);
            DispatchMessage(&msg);
        }
        
        // Do other work
        std::this_thread::sleep_for(std::chrono::milliseconds(100));
    }
    
    // Cleanup
    CleanUPSDK();
    return 0;
}
```

---

## Why SDK Documentation Doesn't Mention This

1. **Assumed knowledge**: Windows developers are expected to know about message pumps
2. **Hidden in sample code**: The samples run a message loop, but in patterns that are easy to overlook
3. **Invisible in many apps**: The SDK works without extra code if your application already runs a message loop
4. **Platform-specific**: The Win32 message pump applies only to the Windows SDK

---

## Key Takeaways

1. **Always process Windows messages** when waiting for SDK callbacks
2. **Use PeekMessage()** for non-blocking waits with a timeout
3. **Use GetMessage()** for the main application loop
4. **Add a sleep** to avoid CPU spinning with PeekMessage()
5. **Test callbacks** to verify the message loop is working
6. **This is not optional**: SDK callbacks will not fire without it

---

## Related Issues

- **Authentication timeout**: Usually caused by a missing message loop
- **Meeting join timeout**: Same cause; `onMeetingStatusChanged()` is never delivered
- **No video frames**: Check that the main application loop processes messages
- **Callbacks delayed**: Process messages more often by shortening the sleep or the work done between passes
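
A rough estimate of callback delay in a `PeekMessage()` loop, assuming a message arrives just after the queue was drained and ignoring dispatch time and timer granularity. The symbols are introduced here for illustration: $t_{\text{work}}$ is the other work per pass, $t_{\text{sleep}}$ is the sleep, and $r$ is the message arrival rate.

$$
t_{\max} \approx t_{\text{work}} + t_{\text{sleep}}, \qquad N_{\text{backlog}} \approx r \cdot t_{\max}
$$

With the 100 ms sleep used in this guide, a hypothetical 20 ms of work, and a hypothetical 30 messages per second, $t_{\max} \approx 120$ ms and $N_{\text{backlog}} \approx 30 \times 0.12 = 3.6$ messages per pass.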

---

## See Also

- [Authentication Flow Pattern](../examples/authentication-pattern.md)
- [Common Build Errors](build-errors.md)
- [SDK Initialization](../SKILL.md#initialization)
