# OAuth 5-Minute Preflight Runbook

Use this before deep debugging. It catches common OAuth failures fast.

## Skill Doc Standard Note

- The standard entrypoint for an agent skill is `SKILL.md`.
- This runbook is a recommended operational convention, not a required skill file.
- In larger skill docs, `SKILL.md` also serves as the navigation entry point.

## 1) Confirm You Chose the Right Flow

- S2S (`account_credentials`) for backend automation on your own account.
- User OAuth (`authorization_code`) for acting on behalf of users.
- Device flow for browserless devices.
- Client credentials for chatbot-only scenarios.

Choosing the wrong flow tends to surface later as scope and token errors.
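
The flow choice can be sketched as a lookup from use case to `grant_type`. The function name and use-case labels are hypothetical. The device value is the standard RFC 8628 grant type and `client_credentials` is the standard RFC 6749 one; both are assumed here to be what Zoom expects.

```bash
# Map a use case to the OAuth grant_type it needs.
# Assumption: pick_grant_type and its labels are hypothetical, for illustration only.
pick_grant_type() {
  case "$1" in
    own-account)        echo "account_credentials" ;;
    on-behalf-of-user)  echo "authorization_code" ;;
    # Assumption: the standard RFC 8628 device grant type applies.
    browserless-device) echo "urn:ietf:params:oauth:grant-type:device_code" ;;
    # Assumption: the standard RFC 6749 client credentials grant type applies.
    chatbot)            echo "client_credentials" ;;
    *)                  echo "unknown use case: $1" >&2; return 1 ;;
  esac
}

pick_grant_type own-account  # prints account_credentials
```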

## 2) Confirm Endpoint Split

- Authorize URL: `https://zoom.us/oauth/authorize`
- Token URL: `https://zoom.us/oauth/token`

If token requests return 404/HTML, verify you are not calling `/oauth/token`.
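
A minimal sketch for telling a wrong URL apart from a rejected request, assuming the token endpoint answers in JSON even when it returns an error. Both function names and the output labels are hypothetical.

```bash
# Classify a token response by HTTP status and Content-Type.
# Assumption: function names and labels are hypothetical; errors come back as JSON.
classify_token_response() {
  case "$1:$2" in
    404:*|*:text/html*)    echo "wrong-endpoint" ;;  # 404 or an HTML page
    200:application/json*) echo "ok" ;;              # token issued
    *:application/json*)   echo "oauth-error" ;;     # endpoint reached, request rejected
    *)                     echo "unknown" ;;
  esac
}

# POST to a URL without credentials and classify what comes back.
probe_token_endpoint() {
  meta=$(curl -s -o /dev/null -w '%{http_code}|%{content_type}' -X POST "$1")
  classify_token_response "${meta%%|*}" "${meta#*|}"
}

classify_token_response 404 "text/html"  # prints wrong-endpoint
```

Try `probe_token_endpoint "https://zoom.us/oauth/token"`. Since the probe sends no credentials, `oauth-error` would suggest the URL itself is right.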

## 3) Confirm Redirect URI Exact Match

- The `redirect_uri` in the token exchange must exactly match the one configured for the app in Marketplace.
- Match the scheme, host, path, and trailing slash.
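
A small sketch of the exact-match check, which calls out the trailing-slash case separately because it is easy to miss by eye. The function name and the `example.com` URIs are hypothetical.

```bash
# Compare the URI you send ($1) with the one configured in Marketplace ($2).
# Assumption: check_redirect_uri and the example URIs are hypothetical.
check_redirect_uri() {
  if [ "$1" = "$2" ]; then
    echo "match"
  elif [ "${1%/}" = "${2%/}" ]; then
    # Identical once one trailing slash is removed from each side.
    echo "mismatch: trailing slash"
    return 1
  else
    echo "mismatch: check scheme, host, and path"
    return 1
  fi
}

check_redirect_uri "https://example.com/callback" "https://example.com/callback"  # prints match
```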

### State Parameter Guardrail

- Always generate and verify `state` for user OAuth flows.
- Expire `state` quickly and accept each value only once.
- If the callback has a `code` but `state` is missing or invalid, reject it and restart auth.
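
The rules above can be sketched with one file per issued `state`. The file-based store, the 600-second lifetime, and the function and variable names are assumptions for illustration, not Zoom requirements.

```bash
# Assumption: STATE_DIR, STATE_TTL, and both functions are hypothetical.
STATE_DIR="${STATE_DIR:-$(mktemp -d)}"
STATE_TTL=600  # seconds; an assumed lifetime

# Create a random 128-bit hex state and record when it was issued.
new_state() {
  state=$(od -An -N16 -tx1 /dev/urandom | tr -d ' \n')
  date +%s > "$STATE_DIR/$state"
  echo "$state"
}

# Succeed only for a known, unexpired state; any known state is deleted on first use.
consume_state() {
  case "$1" in
    ''|*[!0-9a-f]*) return 1 ;;  # reject empty or non-hex input (also blocks path tricks)
  esac
  claimed="$STATE_DIR/$1.claimed.$$"
  # Renaming claims the state, so a second caller finds nothing to move.
  mv "$STATE_DIR/$1" "$claimed" 2>/dev/null || return 1
  issued=$(cat "$claimed")
  rm -f "$claimed"
  [ $(( $(date +%s) - issued )) -le "$STATE_TTL" ]
}
```

Send the output of `new_state` in the authorize request and call `consume_state` on the callback. A real app should also bind `state` to the user's browser session, which this sketch omits.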

## 4) Confirm Scope and App Type Alignment

- Verify the required scopes are added to the app.
- Re-authorize after scope changes so new tokens carry the updated scopes.
- Ensure the app type supports the flow and APIs you are calling.
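
A quick way to spot gaps is to compare granted scopes with required ones. This sketch assumes the token response lists granted scopes as a space-separated string, as in RFC 6749; the function name and scope names are placeholders.

```bash
# Print each required scope that is absent from the granted list.
# $1 = space-separated granted scopes; remaining args = required scopes.
# Assumption: missing_scopes and the scope_* names are hypothetical.
missing_scopes() {
  granted=" $1 "  # pad with spaces so only whole scope names match
  shift
  for scope in "$@"; do
    case "$granted" in
      *" $scope "*) ;;       # granted, nothing to report
      *) echo "$scope" ;;
    esac
  done
}

missing_scopes "scope_a scope_b" scope_a scope_c  # prints scope_c
```

Empty output means every required scope was granted.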

## 5) Confirm Token Lifecycle Handling

- Access tokens expire after about 1 hour.
- Store the latest refresh token after each refresh.
- If a refresh fails, fall back to re-authorization.
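
A minimal sketch of deciding when to renew, assuming you record the issue time and the standard `expires_in` value (in seconds) from the token response. The function name and the 300-second safety margin are assumptions.

```bash
# Succeed when the token is within the safety margin of expiry (or past it).
# $1 = issue time (epoch seconds), $2 = expires_in (seconds), $3 = current time.
# Assumption: needs_refresh and the 300-second margin are hypothetical.
needs_refresh() {
  [ "$3" -ge $(( $1 + $2 - 300 )) ]
}

# Issued at t=1000 with a 3600 s lifetime: renewal starts at t=4300.
if needs_refresh 1000 3600 4400; then echo "refresh now"; fi  # prints refresh now
```

Renewing slightly early reduces the chance of a token expiring between the check and the API call.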

### Refresh Rotation Reminder

- Treat refresh tokens as rotating credentials.
- Persist the new refresh token returned in each refresh response, replacing the old one.
- Reusing a stale refresh token causes intermittent auth failures later.
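
A sketch of refresh with rotation, assuming the standard RFC 6749 `refresh_token` grant and a JSON response with a `refresh_token` field. `TOKEN_FILE` and both functions are hypothetical, and the `sed` extraction is a shortcut, not a full JSON parser.

```bash
# Assumption: TOKEN_FILE and both functions are hypothetical; use a secret store in production.
TOKEN_FILE="${TOKEN_FILE:-./zoom_refresh_token}"

# Extract refresh_token from a JSON response ($1) and replace the stored value.
save_refresh_token() {
  new_token=$(printf '%s\n' "$1" |
    sed -n 's/.*"refresh_token"[[:space:]]*:[[:space:]]*"\([^"]*\)".*/\1/p')
  [ -n "$new_token" ] || return 1  # keep the old token if none was returned
  tmp=$(mktemp "$TOKEN_FILE.XXXXXX") || return 1
  # Write to a temp file, then rename, so the stored token is never half-written.
  printf '%s\n' "$new_token" > "$tmp" && mv "$tmp" "$TOKEN_FILE"
}

# Refresh, persist the rotated token, then print the response.
refresh_access_token() {
  response=$(curl -sS -X POST "https://zoom.us/oauth/token" \
    -u "$ZOOM_CLIENT_ID:$ZOOM_CLIENT_SECRET" \
    --data-urlencode "grant_type=refresh_token" \
    --data-urlencode "refresh_token=$(cat "$TOKEN_FILE")") || return 1
  save_refresh_token "$response" || { echo "refresh failed: re-authorize" >&2; return 1; }
  printf '%s\n' "$response"
}
```

The new token is saved before the response is used, so a later crash does not leave a stale token on disk. Concurrent workers would also need a lock around the refresh.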

## 6) Quick Probes

- The token endpoint returns JSON containing `access_token`.
- An API call to `/v2/users/me` succeeds with the bearer token.
- The redirect callback receives a `code` and a valid `state`.

### Copy/Paste Validation Commands

Use these to verify OAuth plumbing in under a minute.

```bash
# 1) S2S token request
curl -X POST "https://zoom.us/oauth/token" \
  -H "Authorization: Basic $(printf '%s:%s' "$ZOOM_CLIENT_ID" "$ZOOM_CLIENT_SECRET" | base64)" \
  -H "Content-Type: application/x-www-form-urlencoded" \
  -d "grant_type=account_credentials&account_id=$ZOOM_ACCOUNT_ID"

# 2) User auth-code exchange
curl -X POST "https://zoom.us/oauth/token" \
  -H "Authorization: Basic $(printf '%s:%s' "$ZOOM_CLIENT_ID" "$ZOOM_CLIENT_SECRET" | base64)" \
  -H "Content-Type: application/x-www-form-urlencoded" \
  -d "grant_type=authorization_code&code=$ZOOM_AUTH_CODE&redirect_uri=$ZOOM_REDIRECT_URI"

# 3) Token health check
curl -X GET "https://api.zoom.us/v2/users/me" \
  -H "Authorization: Bearer $ZOOM_ACCESS_TOKEN"
```

## 7) Fast Decision Tree

- **4709 redirect mismatch** -> make the redirect URI match the Marketplace config exactly.
- **4702/4704 invalid client** -> check that the client credentials are correct and belong to the intended app.
- **4733/4734 code errors** -> the auth code is expired or invalid; restart the consent flow.
- **Scopes missing** -> add the scopes, then re-authorize.
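
The numeric branches above can be sketched as a lookup for scripts or log triage. The function name and message wording are hypothetical, and it assumes you have already extracted the error code.

```bash
# Map an error code from the decision tree to a next step.
# Assumption: triage_oauth_error and its messages are hypothetical.
triage_oauth_error() {
  case "$1" in
    4709)      echo "fix redirect URI" ;;
    4702|4704) echo "check client credentials and app" ;;
    4733|4734) echo "restart consent flow" ;;
    *)         echo "unlisted code: check scopes and app type" ;;
  esac
}

triage_oauth_error 4709  # prints fix redirect URI
```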

## 8) Flow-to-App-Type Guardrail

- If using `account_credentials`, the app must support the S2S flow.
- If using `authorization_code`, the app and its redirect configuration must support user consent.
- If auth appears valid but API calls fail, recheck your assumptions about app type, scope level, and account ownership.
