---
name: zoom-oauth
description: Reference skill for Zoom authentication. Use after routing to an auth workflow when choosing app credentials, grant types, scopes, token refresh behavior, or debugging Zoom OAuth failures.
user-invocable: false
triggers:
  - zoom oauth
  - zoom authentication
  - zoom authorization
  - server to server oauth
  - s2s oauth
  - zoom access token
  - zoom refresh token
  - authorization code flow
  - device authorization
  - pkce
  - zoom api authentication
  - oauth error 4709
  - oauth error 4733
  - oauth error 4735
  - redirect uri mismatch
---

# Zoom OAuth

Background reference for Zoom auth and token lifecycle behavior. Prefer `setup-zoom-oauth` first, then use this skill for the exact flow, scope, and error details.

Authentication and authorization for Zoom APIs.

## 📖 Complete Documentation

For comprehensive guides, production patterns, and troubleshooting, see the **[Integrated Index](#integrated-index)** section below.

Quick navigation:
- **[5-Minute Runbook](RUNBOOK.md)** - Preflight checks before deep debugging
- **[OAuth Flows](concepts/oauth-flows.md)** - Which flow to use and how each works
- **[Token Lifecycle](concepts/token-lifecycle.md)** - Expiration, refresh, and revocation
- **[Production Examples](examples/s2s-oauth-redis.md)** - Redis caching, MySQL storage, auto-refresh
- **[Troubleshooting](troubleshooting/common-errors.md)** - Error codes 4700-4741

## Prerequisites

- Zoom app created in [Marketplace](https://marketplace.zoom.us/)
- Client ID and Client Secret
- For S2S OAuth: Account ID

## Four Authorization Use Cases

| Use Case | App Type | Grant Type | Industry Name |
|----------|----------|------------|---------------|
| **Account Authorization** | Server-to-Server | `account_credentials` | Client Credentials Grant, M2M, Two-legged OAuth |
| **User Authorization** | General | `authorization_code` | Authorization Code Grant, Three-legged OAuth |
| **Device Authorization** | General | `urn:ietf:params:oauth:grant-type:device_code` | Device Authorization Grant (RFC 8628) |
| **Client Authorization** | General | `client_credentials` | Client Credentials Grant (chatbot-scoped) |

### Industry Terminology

| Term | Meaning |
|------|---------|
| **Two-legged OAuth** | No user involved (client ↔ server) |
| **Three-legged OAuth** | User involved (user ↔ client ↔ server) |
| **M2M** | Machine-to-Machine (backend services) |
| **Public client** | Can't keep secrets (mobile, SPA) → use PKCE |
| **Confidential client** | Can keep secrets (backend servers) |
| **PKCE** | Proof Key for Code Exchange (RFC 7636), pronounced "pixy" |

### Which Flow Should I Use?

```
                              ┌─────────────────────┐
                              │  What are you       │
                              │  building?          │
                              └──────────┬──────────┘
                                         │
                    ┌────────────────────┼────────────────────┐
                    │                    │                    │
                    ▼                    ▼                    ▼
          ┌─────────────────┐  ┌─────────────────┐  ┌─────────────────┐
          │  Backend        │  │  App for other  │  │  Chatbot only   │
          │  automation     │  │  users/accounts │  │  (Team Chat)    │
          │  (your account) │  │                 │  │                 │
          └────────┬────────┘  └────────┬────────┘  └────────┬────────┘
                   │                    │                    │
                   ▼                    │                    ▼
          ┌─────────────────┐           │           ┌─────────────────┐
          │    ACCOUNT      │           │           │     CLIENT      │
          │   (S2S OAuth)   │           │           │   (Chatbot)     │
          └─────────────────┘           │           └─────────────────┘
                                        │
                                        ▼
                              ┌─────────────────────┐
                              │  Does device have   │
                              │  a browser?         │
                              └──────────┬──────────┘
                                         │
                         ┌───────────────┴───────────────┐
                         │ NO                         YES│
                         ▼                               ▼
          ┌─────────────────────────┐         ┌─────────────────┐
          │        DEVICE           │         │      USER       │
          │     (Device Flow)       │         │  (Auth Code)    │
          │                         │         │                 │
          │ Examples:               │         │ + PKCE if       │
          │ • Smart TV              │         │   public client │
          │ • Meeting SDK device    │         │                 │
          └─────────────────────────┘         └─────────────────┘
```
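
The decision tree can be sketched as a small function that returns the grant type to use. The helper name `chooseFlow` and its option names and values are hypothetical; only the grant type strings come from the use case table.

```javascript
// Hypothetical helper that mirrors the decision tree; option names are illustrative.
function chooseFlow({ target, hasBrowser = true, isPublicClient = false }) {
  switch (target) {
    case 'own-account': // backend automation on your own account
      return { grantType: 'account_credentials', pkceRequired: false };
    case 'chatbot': // Team Chat bot only
      return { grantType: 'client_credentials', pkceRequired: false };
    case 'other-users':
      if (!hasBrowser) {
        return {
          grantType: 'urn:ietf:params:oauth:grant-type:device_code',
          pkceRequired: false,
        };
      }
      // Public clients (mobile, SPA, desktop) add PKCE to the code flow
      return { grantType: 'authorization_code', pkceRequired: isPublicClient };
    default:
      throw new Error(`Unknown target: ${target}`);
  }
}

console.log(chooseFlow({ target: 'other-users', isPublicClient: true }).grantType);
// authorization_code
```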

---

## Account Authorization (Server-to-Server OAuth)

For backend automation without user interaction.

### Request Access Token

```bash
POST https://zoom.us/oauth/token?grant_type=account_credentials&account_id={ACCOUNT_ID}

Headers:
Authorization: Basic {Base64(ClientID:ClientSecret)}
```

### Response

```json
{
  "access_token": "eyJ...",
  "token_type": "bearer",
  "expires_in": 3600,
  "scope": "user:read:user:admin",
  "api_url": "https://api.zoom.us"
}
```

### Refresh

Access tokens expire after **1 hour**. No separate refresh flow - just request a new token.
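
Because there is no refresh token, a backend typically caches the access token and requests a new one shortly before it expires. A minimal in-memory sketch, assuming Node 18+ (global `fetch`); `createS2STokenProvider`, the injectable `fetchImpl` and `now` parameters, and the 60-second margin are illustrative choices, not part of Zoom's API.

```javascript
// Hypothetical helper: caches one S2S token in process memory.
function createS2STokenProvider({
  accountId,
  clientId,
  clientSecret,
  fetchImpl = fetch, // injectable so tests can avoid the network
  now = Date.now,
}) {
  const SAFETY_MARGIN_MS = 60 * 1000; // assumption: renew one minute early
  const basic = Buffer.from(`${clientId}:${clientSecret}`).toString('base64');
  let cached = null;

  return async function getToken() {
    if (cached && now() < cached.expiresAt - SAFETY_MARGIN_MS) {
      return cached.token;
    }
    const query = new URLSearchParams({
      grant_type: 'account_credentials',
      account_id: accountId,
    });
    const res = await fetchImpl(`https://zoom.us/oauth/token?${query}`, {
      method: 'POST',
      headers: { Authorization: `Basic ${basic}` },
    });
    if (!res.ok) throw new Error(`Token request failed: HTTP ${res.status}`);

    const body = await res.json();
    // expires_in is in seconds; store an absolute expiry in milliseconds
    cached = { token: body.access_token, expiresAt: now() + body.expires_in * 1000 };
    return cached.token;
  };
}
```

An in-memory cache is per process; when several instances share one account, a shared cache such as Redis avoids redundant token requests.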

---

## User Authorization (Authorization Code Flow)

For apps that act on behalf of users.

### Step 1: Redirect User to Authorize

```
https://zoom.us/oauth/authorize?response_type=code&client_id={CLIENT_ID}&redirect_uri={REDIRECT_URI}
```

Use `https://zoom.us/oauth/authorize` for consent, but `https://zoom.us/oauth/token` for token exchange.

**Optional Parameters:**

| Parameter | Description |
|-----------|-------------|
| `state` | Random value returned unchanged on the callback; verify it to prevent CSRF |
| `code_challenge` | For PKCE (see below) |
| `code_challenge_method` | `S256` or `plain` (default: plain) |
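
The `redirect_uri` value must be URL-encoded when it goes into the query string, and `state` should be unguessable and remembered for the callback. A minimal sketch of both; `buildAuthorizeUrl`, the `session` object, and its `oauthState` key are hypothetical stand-ins for your own session layer.

```javascript
const { randomBytes } = require('node:crypto');

// Hypothetical helper: `session` is any per-user store that survives the redirect.
function buildAuthorizeUrl({ clientId, redirectUri, session }) {
  session.oauthState = randomBytes(16).toString('hex');

  // URLSearchParams percent-encodes redirect_uri
  const query = new URLSearchParams({
    response_type: 'code',
    client_id: clientId,
    redirect_uri: redirectUri,
    state: session.oauthState,
  });
  return `https://zoom.us/oauth/authorize?${query}`;
}

const session = {};
console.log(
  buildAuthorizeUrl({ clientId: 'CLIENT_ID', redirectUri: 'https://example.com/', session })
);
```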

### Step 2: User Authorizes

- The user signs in and grants permission
- Zoom redirects to `redirect_uri` with the authorization code:
  ```
  https://example.com/?code={AUTHORIZATION_CODE}
  ```
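
The callback handler should reject the request unless the returned `state` matches the value saved before the redirect. A minimal sketch, assuming `state` was sent in Step 1 and stored under a hypothetical `session.oauthState` key; `readAuthorizationCode` is an illustrative name.

```javascript
// Hypothetical helper: validates the callback URL and returns the code.
function readAuthorizationCode(callbackUrl, session) {
  const params = new URL(callbackUrl).searchParams;

  // Consume the stored state so it cannot be replayed
  const expected = session.oauthState;
  delete session.oauthState;

  if (!expected || params.get('state') !== expected) {
    throw new Error('State mismatch: possible CSRF');
  }
  const code = params.get('code');
  if (!code) throw new Error('Callback did not include an authorization code');
  return code;
}

console.log(
  readAuthorizationCode('https://example.com/?code=abc123&state=xyz', { oauthState: 'xyz' })
); // abc123
```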

### Step 3: Exchange Code for Token

```bash
POST https://zoom.us/oauth/token?grant_type=authorization_code&code={CODE}&redirect_uri={REDIRECT_URI}

Headers:
Authorization: Basic {Base64(ClientID:ClientSecret)}
```

**With PKCE:** Add `code_verifier` parameter.
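
The same exchange can be sketched in Node 18+ (global `fetch`), with `code_verifier` added only when PKCE was used. `exchangeCode` and the injectable `fetchImpl` parameter are hypothetical names; the endpoint and query parameters match the request above.

```javascript
// Hypothetical helper: trades an authorization code for tokens.
async function exchangeCode({
  code,
  redirectUri, // must be the same value sent to /oauth/authorize
  clientId,
  clientSecret,
  codeVerifier, // set only when the authorize request used PKCE
  fetchImpl = fetch,
}) {
  const query = new URLSearchParams({
    grant_type: 'authorization_code',
    code,
    redirect_uri: redirectUri,
  });
  if (codeVerifier) query.set('code_verifier', codeVerifier);

  const basic = Buffer.from(`${clientId}:${clientSecret}`).toString('base64');
  const res = await fetchImpl(`https://zoom.us/oauth/token?${query}`, {
    method: 'POST',
    headers: { Authorization: `Basic ${basic}` },
  });
  if (!res.ok) throw new Error(`Code exchange failed: HTTP ${res.status}`);
  return res.json();
}
```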

### Response

```json
{
  "access_token": "eyJ...",
  "token_type": "bearer",
  "refresh_token": "eyJ...",
  "expires_in": 3600,
  "scope": "user:read:user",
  "api_url": "https://api.zoom.us"
}
```

### Refresh Token

```bash
POST https://zoom.us/oauth/token?grant_type=refresh_token&refresh_token={REFRESH_TOKEN}

Headers:
Authorization: Basic {Base64(ClientID:ClientSecret)}
```

- Access tokens expire after **1 hour**
- Refresh token lifetime can vary; ~90 days is common for some user-based flows. Don't hard-code it: detect refresh failures at runtime and fall back to re-authorization.
- Each refresh returns a new refresh token; always save it and use it for the next refresh
- If the refresh token expires, redirect the user to the authorization URL to restart the flow
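
These rules can be sketched as a refresh routine that persists the rotated refresh token before returning. It assumes Node 18+ and a hypothetical `store` with async `load` and `save` methods.

```javascript
async function refreshAccessToken({ userId, store, clientId, clientSecret, fetchImpl = fetch }) {
  const { refreshToken } = await store.load(userId);
  const query = new URLSearchParams({
    grant_type: 'refresh_token',
    refresh_token: refreshToken,
  });
  const basic = Buffer.from(`${clientId}:${clientSecret}`).toString('base64');

  const res = await fetchImpl(`https://zoom.us/oauth/token?${query}`, {
    method: 'POST',
    headers: { Authorization: `Basic ${basic}` },
  });
  if (!res.ok) throw new Error(`Refresh failed: HTTP ${res.status}`);

  const body = await res.json();
  // Save the rotated refresh token before handing out the access token
  await store.save(userId, {
    accessToken: body.access_token,
    refreshToken: body.refresh_token,
  });
  return body.access_token;
}
```

If several workers can refresh for the same user, serialize those calls (for example with a per-user lock) so two requests do not race on the same refresh token.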

### User-Level vs Account-Level Apps

| Type | Who Can Authorize | Scope Access |
|------|-------------------|--------------|
| **User-level** | Any individual user | Scoped to themselves |
| **Account-level** | User with admin permissions | Account-wide access (admin scopes) |

---

## Device Authorization (Device Flow)

For devices without browsers (e.g., Meeting SDK apps).

### Prerequisites

Enable "Use App on Device" in: Features > Embed > Enable Meeting SDK

### Step 1: Request Device Code

```bash
POST https://zoom.us/oauth/devicecode?client_id={CLIENT_ID}

Headers:
Authorization: Basic {Base64(ClientID:ClientSecret)}
```

### Response

```json
{
  "device_code": "DEVICE_CODE",
  "user_code": "abcd1234",
  "verification_uri": "https://zoom.us/oauth_device",
  "verification_uri_complete": "https://zoom.us/oauth/device/complete/{CODE}",
  "expires_in": 900,
  "interval": 5
}
```

### Step 2: User Authorization

Direct the user to either:
- `verification_uri`, displaying `user_code` for manual entry, OR
- `verification_uri_complete` (user code prefilled)

The user signs in and allows the app.
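
Steps 1 and 2 can be sketched together: request the device code, keep the fields needed for polling, and build the text shown on screen. This assumes Node 18+; `startDeviceAuthorization`, `fetchImpl`, and the prompt wording are hypothetical, while the response fields come from the sample response above.

```javascript
// Hypothetical helper: starts the device flow and returns what the UI and poller need.
async function startDeviceAuthorization({ clientId, clientSecret, fetchImpl = fetch }) {
  const basic = Buffer.from(`${clientId}:${clientSecret}`).toString('base64');
  const query = new URLSearchParams({ client_id: clientId });

  const res = await fetchImpl(`https://zoom.us/oauth/devicecode?${query}`, {
    method: 'POST',
    headers: { Authorization: `Basic ${basic}` },
  });
  if (!res.ok) throw new Error(`Device code request failed: HTTP ${res.status}`);

  const body = await res.json();
  return {
    deviceCode: body.device_code, // used for polling; not shown to the user
    interval: body.interval, // seconds between polls
    expiresIn: body.expires_in, // seconds until the codes expire
    prompt: `Go to ${body.verification_uri} and enter ${body.user_code}`,
    prefilledUrl: body.verification_uri_complete,
  };
}
```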

### Step 3: Poll for Token

Poll every `interval` seconds (5 in the Step 1 sample response) until the user authorizes:

```bash
POST https://zoom.us/oauth/token?grant_type=urn:ietf:params:oauth:grant-type:device_code&device_code={DEVICE_CODE}

Headers:
Authorization: Basic {Base64(ClientID:ClientSecret)}
```

### Response

```json
{
  "access_token": "eyJ...",
  "token_type": "bearer",
  "refresh_token": "eyJ...",
  "expires_in": 3599,
  "scope": "user:read:user user:read:token",
  "api_url": "https://api.zoom.us"
}
```

### Polling Responses

| Response | Meaning | Action |
|----------|---------|--------|
| Token returned | User authorized | Store tokens, done |
| `error: authorization_pending` | User hasn't authorized yet | Keep polling at interval |
| `error: slow_down` | Polling too fast | Increase interval by 5 seconds |
| `error: expired_token` | Device code expired (15 min) | Restart flow from Step 1 |
| `error: access_denied` | User denied authorization | Handle denial, don't retry |

### Polling Implementation

```javascript
async function pollForToken(deviceCode, interval) {
  while (true) {
    await sleep(interval * 1000);
    
    try {
      const response = await axios.post(
        `https://zoom.us/oauth/token?grant_type=urn:ietf:params:oauth:grant-type:device_code&device_code=${deviceCode}`,
        null,
        { headers: { 'Authorization': `Basic ${credentials}` } }
      );
      return response.data; // Success - got tokens
    } catch (error) {
      const err = error.response?.data?.error;
      if (err === 'authorization_pending') continue;
      if (err === 'slow_down') { interval += 5; continue; }
      throw error; // expired_token or access_denied
    }
  }
}
```

### Refresh

Same as User Authorization. If the refresh token expires, restart the device flow from Step 1.

---

## Client Authorization (Chatbot)

For chatbot message operations only.

### Request Token

```bash
POST https://zoom.us/oauth/token?grant_type=client_credentials

Headers:
Authorization: Basic {Base64(ClientID:ClientSecret)}
```

### Response

```json
{
  "access_token": "eyJ...",
  "token_type": "bearer",
  "expires_in": 3600,
  "scope": "imchat:bot",
  "api_url": "https://api.zoom.us"
}
```

### Refresh

Tokens expire after **1 hour**. No refresh flow - just request a new token.

---

## Using Access Tokens

### Call API

```bash
GET https://api.zoom.us/v2/users/me

Headers:
Authorization: Bearer {ACCESS_TOKEN}
```

### Me Context

Replace `userID` with `me` to target the token's associated user:

| Endpoint | Methods |
|----------|---------|
| `/v2/users/me` | GET, PATCH |
| `/v2/users/me/token` | GET |
| `/v2/users/me/meetings` | GET, POST |
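
Since access tokens last an hour, API wrappers often retry once with a fresh token. A minimal sketch, assuming Node 18+, that an expired token yields HTTP 401, and a hypothetical `getToken({ forceRefresh })` callback supplied by your token layer; `zoomGet` is an illustrative name.

```javascript
// Hypothetical helper: GET with a Bearer token and a single retry on 401.
async function zoomGet(path, { getToken, fetchImpl = fetch }) {
  const send = (token) =>
    fetchImpl(`https://api.zoom.us/v2${path}`, {
      headers: { Authorization: `Bearer ${token}` },
    });

  let res = await send(await getToken({ forceRefresh: false }));
  if (res.status === 401) {
    // Assumption: 401 means the cached token expired or was revoked
    res = await send(await getToken({ forceRefresh: true }));
  }
  if (!res.ok) throw new Error(`GET ${path} failed: HTTP ${res.status}`);
  return res.json();
}
```

For example, `await zoomGet('/users/me', { getToken })` would fetch the token's associated user. Retrying only once prevents a loop when the new token is rejected too.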

---

## Revoke Access Token

Works for all authorization types.

```bash
POST https://zoom.us/oauth/revoke?token={ACCESS_TOKEN}

Headers:
Authorization: Basic {Base64(ClientID:ClientSecret)}
```

### Response

```json
{
  "status": "success"
}
```
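
A "disconnect" action usually pairs revocation with deleting the locally stored tokens. A minimal sketch, assuming Node 18+ and a hypothetical `store` with an async `remove` method; `revokeAndForget` is an illustrative name.

```javascript
// Hypothetical helper: revokes at Zoom, then clears the local copy.
async function revokeAndForget({ userId, accessToken, store, clientId, clientSecret, fetchImpl = fetch }) {
  const basic = Buffer.from(`${clientId}:${clientSecret}`).toString('base64');
  const query = new URLSearchParams({ token: accessToken });

  const res = await fetchImpl(`https://zoom.us/oauth/revoke?${query}`, {
    method: 'POST',
    headers: { Authorization: `Basic ${basic}` },
  });
  if (!res.ok) throw new Error(`Revoke failed: HTTP ${res.status}`);

  const { status } = await res.json();
  if (status !== 'success') throw new Error(`Unexpected revoke status: ${status}`);

  // Delete only after Zoom confirms, so a failed revoke can be retried
  await store.remove(userId);
}
```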

---

## PKCE (Proof Key for Code Exchange)

For public clients that can't securely store secrets (mobile apps, SPAs, desktop apps).

### When to Use PKCE

| Client Type | Use PKCE? | Why |
|-------------|-----------|-----|
| Mobile app | **Yes** | Can't securely store client secret |
| Single Page App (SPA) | **Yes** | JavaScript is visible to users |
| Desktop app | **Yes** | Binary can be decompiled |
| Meeting SDK (client-side) | **Yes** | Runs on user's device |
| Backend server | Optional | Can keep secrets, but PKCE adds security |

### How PKCE Works

```
┌──────────┐                              ┌──────────┐                    ┌──────────┐
│  Client  │                              │   Zoom   │                    │   Zoom   │
│   App    │                              │  Auth    │                    │  Token   │
└────┬─────┘                              └────┬─────┘                    └────┬─────┘
     │                                         │                              │
     │ 1. Generate code_verifier (random)      │                              │
     │ 2. Create code_challenge = SHA256(verifier)                            │
     │                                         │                              │
     │ ─────── /authorize + code_challenge ──► │                              │
     │                                         │                              │
     │ ◄────── authorization_code ──────────── │                              │
     │                                         │                              │
     │ ─────────────── /token + code_verifier ─┼────────────────────────────► │
     │                                         │                              │
     │                                         │     Verify: SHA256(verifier) │
     │                                         │            == challenge      │
     │                                         │                              │
     │ ◄───────────────────────────────────────┼─────── access_token ──────── │
     │                                         │                              │
```
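
For the `S256` method, the challenge is the SHA-256 digest of the verifier encoded as unpadded base64url. The sketch below models the check an authorization server performs under RFC 7636, using that RFC's Appendix B test vector; `s256` and `verifyPkce` are hypothetical names, and this is not Zoom's server code.

```javascript
const { createHash } = require('node:crypto');

// BASE64URL(SHA256(verifier)), without padding
const s256 = (verifier) => createHash('sha256').update(verifier).digest('base64url');

// Hypothetical model of the check at the token endpoint
const verifyPkce = (verifier, storedChallenge) => s256(verifier) === storedChallenge;

// Test vector from RFC 7636, Appendix B
const verifier = 'dBjftJeZ4CVP-mB92K27uhbUJU1p1r_wW1gFWFOEjXk';
const challenge = 'E9Melhoa2OwvFrEMTJguCHaoeK1t8URWbuGJSstw-cM';

console.log(verifyPkce(verifier, challenge)); // true
console.log(verifyPkce('attacker-guess', challenge)); // false
```

An attacker who intercepts the authorization code does not have the verifier, so the stolen code cannot be exchanged.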

### Implementation (Node.js)

```javascript
const crypto = require('crypto');

function generatePKCE() {
  const verifier = crypto.randomBytes(32).toString('base64url');
  const challenge = crypto.createHash('sha256').update(verifier).digest('base64url');
  return { verifier, challenge };
}

const pkce = generatePKCE();

const authUrl = `https://zoom.us/oauth/authorize?` +
  `response_type=code&` +
  `client_id=${CLIENT_ID}&` +
  `redirect_uri=${REDIRECT_URI}&` +
  `code_challenge=${pkce.challenge}&` +
  `code_challenge_method=S256`;

// Store pkce.verifier in session for callback
```

### Token Exchange with PKCE

```bash
POST https://zoom.us/oauth/token?grant_type=authorization_code&code={CODE}&redirect_uri={REDIRECT_URI}&code_verifier={VERIFIER}

Headers:
Authorization: Basic {Base64(ClientID:ClientSecret)}
```

---

## Deauthorization

When a user removes your app, Zoom sends a webhook to your Deauthorization Notification Endpoint URL.

### Webhook Event

```json
{
  "event": "app_deauthorized",
  "event_ts": 1740439732278,
  "payload": {
    "account_id": "ACCOUNT_ID",
    "user_id": "USER_ID",
    "signature": "SIGNATURE",
    "deauthorization_time": "2019-06-17T13:52:28.632Z",
    "client_id": "CLIENT_ID"
  }
}
```

### Requirements

- **Delete all associated user data** after receiving this event
- **Verify the webhook signature** using the secret token (the verification token was deprecated in Oct 2023)
- Only public apps receive deauthorization webhooks (not private/dev apps)
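
A minimal sketch of signature verification with the secret token. The header names (`x-zm-signature`, `x-zm-request-timestamp`), the `v0:{timestamp}:{body}` message format, and the `v0=` prefix are assumptions here; confirm them against Zoom's webhook documentation. `isValidZoomWebhook` is a hypothetical name.

```javascript
const { createHmac, timingSafeEqual } = require('node:crypto');

// Hypothetical helper. rawBody is the request body exactly as received.
function isValidZoomWebhook(headers, rawBody, secretToken) {
  // Assumption: header names and message format below match Zoom's current scheme
  const timestamp = headers['x-zm-request-timestamp'];
  const received = headers['x-zm-signature'];
  if (!timestamp || !received) return false;

  const digest = createHmac('sha256', secretToken)
    .update(`v0:${timestamp}:${rawBody}`)
    .digest('hex');

  const expected = Buffer.from(`v0=${digest}`);
  const actual = Buffer.from(received);
  // timingSafeEqual throws on unequal lengths, so compare lengths first
  return expected.length === actual.length && timingSafeEqual(expected, actual);
}
```

Verify before deleting anything; otherwise a forged `app_deauthorized` request could wipe a user's data.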

---

## Pre-Approval Flow

Some Zoom accounts require Marketplace admin pre-approval before users can authorize apps.

- Users can request pre-approval from their admin
- Account-level apps (admin scopes) require appropriate role permissions

---

## Active Apps Notifier (AAN)

In-meeting feature showing apps with real-time access to content.

- Displays icon + tooltip with app info, content type being accessed, approving account
- Supported: Zoom client 5.6.7+, Meeting SDK 5.9.0+

---

## OAuth Scopes

### Scope Types

| Type | Description | For |
|------|-------------|-----|
| **Classic scopes** | Legacy scopes (user, admin, master levels) | Existing apps |
| **Granular scopes** | Fine-grained scopes that can individually be marked optional | New apps |

### Classic Scopes

For previously-created apps. Three levels:
- **User-level**: Access to individual user's data
- **Admin-level**: Account-wide access, requires admin role
- **Master-level**: For master-sub account setups, requires account owner

Full list: https://developers.zoom.us/docs/integrations/oauth-scopes/

### Granular Scopes

For new apps. Format: `<service>:<action>:<data_claim>:<access>`

| Component | Values |
|-----------|--------|
| **service** | `meeting`, `webinar`, `user`, `recording`, etc. |
| **action** | `read`, `write`, `update`, `delete` |
| **data_claim** | Data category (e.g., `participants`, `settings`) |
| **access** | empty (user), `admin`, `master` |

Example: `meeting:read:list_meetings:admin`

Full list: https://developers.zoom.us/docs/integrations/oauth-scopes-granular/
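
The format can be sketched as a parser, which is handy for spotting scopes that need an admin or account owner. `parseGranularScope` is a hypothetical helper; it assumes its input is already a granular scope and reports an empty access component as `user`.

```javascript
// Hypothetical helper for <service>:<action>:<data_claim>[:<access>]
function parseGranularScope(scope) {
  const parts = scope.split(':');
  if (parts.length < 3 || parts.length > 4) {
    throw new Error(`Not a granular scope: ${scope}`);
  }
  const [service, action, dataClaim, access] = parts;
  // A missing or empty access component means user-level
  return { service, action, dataClaim, access: access || 'user' };
}

console.log(parseGranularScope('meeting:read:list_meetings:admin').access); // admin
console.log(parseGranularScope('user:read:user').access); // user
```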

### Optional Scopes

Granular scopes can be marked as **optional** - users choose whether to grant them.

**Basic authorization** (uses build flow defaults):
```
https://zoom.us/oauth/authorize?response_type=code&client_id={CLIENT_ID}&redirect_uri={REDIRECT_URI}
```

**Advanced authorization** (custom scopes per request):
```
https://zoom.us/oauth/authorize?client_id={CLIENT_ID}&response_type=code&redirect_uri={REDIRECT_URI}&scope={required_scopes}&optional_scope={optional_scopes}
```

**Include previously granted scopes:**
```
https://zoom.us/oauth/authorize?...&include_granted_scopes&scope={additional_scopes}
```
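
Because users can decline optional scopes, the app should compare what it requested against the `scope` field of the token response. A minimal sketch; both function names are hypothetical, and it assumes `scope` and `optional_scope` take space-separated lists like the `scope` field in the token responses above.

```javascript
// Hypothetical helper: builds an advanced authorization URL.
function buildScopedAuthorizeUrl({ clientId, redirectUri, required, optional = [], includeGranted = false }) {
  // Assumption: scope lists are space-separated (encoded as %20)
  const list = (scopes) => encodeURIComponent(scopes.join(' '));
  const parts = [
    `client_id=${encodeURIComponent(clientId)}`,
    'response_type=code',
    `redirect_uri=${encodeURIComponent(redirectUri)}`,
    `scope=${list(required)}`,
  ];
  if (optional.length > 0) parts.push(`optional_scope=${list(optional)}`);
  if (includeGranted) parts.push('include_granted_scopes'); // flag with no value
  return `https://zoom.us/oauth/authorize?${parts.join('&')}`;
}

// Hypothetical helper: optional scopes absent from the token response.
function declinedScopes(tokenResponse, optional) {
  const granted = new Set(tokenResponse.scope.split(' '));
  return optional.filter((scope) => !granted.has(scope));
}

console.log(declinedScopes({ scope: 'user:read:user' }, ['user:read:token']));
// [ 'user:read:token' ]
```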

### Migrating Classic to Granular

1. Manage > select app > edit
2. Scope page > Development tab > click **Migrate**
3. Review the auto-assigned granular scopes, remove any you don't need, and mark optional ones
4. Test the app with the migrated scopes
5. Production tab > click **Migrate**

**Notes:**
- No review needed if only migrating or reducing scopes
- Existing user tokens continue with classic scope values until re-authorization
- New users get granular scopes after migration

---

## Common Error Codes

| Code | Message | Solution |
|------|---------|----------|
| 4700 | Token cannot be empty | Check Authorization header has valid token |
| 4702/4704 | Invalid client | Verify Client ID and Client Secret |
| 4705 | Grant type not supported | Use: `account_credentials`, `authorization_code`, `refresh_token`, `urn:ietf:params:oauth:grant-type:device_code`, or `client_credentials` |
| 4706 | Client ID or secret missing | Add credentials to header or request params |
| 4709 | Redirect URI mismatch | Ensure redirect_uri matches app configuration exactly (including trailing slash) |
| 4711 | Refresh token invalid | Token scopes don't match client scopes |
| 4717 | App has been disabled | Contact Zoom support |
| 4733 | Code is expired | Authorization codes expire in 5 minutes - restart flow |
| 4734 | Invalid authorization code | Regenerate authorization code |
| 4735 | Owner of token does not exist | User was removed from account - re-authorize |
| 4741 | Token has been revoked | Use the most recent token from latest authorization |

See [references/oauth-errors.md](references/oauth-errors.md) for the complete error list.
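
The table can be folded into a coarse triage step so an app knows whether to fix configuration or restart authorization. The grouping, the action labels, and `triageOAuthError` are hypothetical; the sketch assumes you have already extracted the numeric code from the error response.

```javascript
// Hypothetical grouping of the codes in the table above.
const ERROR_ACTIONS = {
  'fix-request': [4700, 4705], // empty token or unsupported grant type
  'fix-config': [4702, 4704, 4706, 4709], // credentials or redirect URI
  reauthorize: [4711, 4733, 4734, 4735], // start the authorization flow again
  'use-latest-token': [4741], // token was revoked
  'contact-support': [4717], // app disabled
};

function triageOAuthError(code) {
  const match = Object.entries(ERROR_ACTIONS).find(([, codes]) => codes.includes(code));
  return match ? match[0] : 'unknown';
}

console.log(triageOAuthError(4709)); // fix-config
console.log(triageOAuthError(4733)); // reauthorize
```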

---

## Quick Reference

| Flow | Grant Type | Token Expiry | Refresh |
|------|------------|--------------|---------|
| Account (S2S) | `account_credentials` | 1 hour | Request new token |
| User | `authorization_code` | 1 hour | Use `refresh_token` (~90-day lifetime, may vary) |
| Device | `urn:ietf:params:oauth:grant-type:device_code` | 1 hour | Use `refresh_token` (~90-day lifetime, may vary) |
| Client (Chatbot) | `client_credentials` | 1 hour | Request new token |

---

## Demo Guidance

If you build an OAuth demo app, document its runtime base URL in that demo project's own
README or `.env.example`, not in this shared skill.

## Resources

- **OAuth docs**: https://developers.zoom.us/docs/integrations/oauth/
- **S2S OAuth docs**: https://developers.zoom.us/docs/internal-apps/s2s-oauth/
- **PKCE blog**: https://developers.zoom.us/blog/pcke-oauth-with-postman-rest-api/
- **Classic scopes**: https://developers.zoom.us/docs/integrations/oauth-scopes/
- **Granular scopes**: https://developers.zoom.us/docs/integrations/oauth-scopes-granular/

---

## Integrated Index

_This section was migrated from `SKILL.md`._

## Quick Start Path

**If you're new to Zoom OAuth, follow this order:**

1. **Run preflight checks first** → [RUNBOOK.md](RUNBOOK.md)

2. **Choose your OAuth flow** → [concepts/oauth-flows.md](concepts/oauth-flows.md)
   - 4 flows: S2S (backend), User (SaaS), Device (no browser), Chatbot
   - Decision matrix: Which flow fits your use case?

3. **Understand token lifecycle** → [concepts/token-lifecycle.md](concepts/token-lifecycle.md)
   - **CRITICAL**: How tokens expire, refresh, and revoke
   - Common pitfalls: refresh token rotation

4. **Implement your flow** → Jump to examples:
   - Backend automation → [examples/s2s-oauth-redis.md](examples/s2s-oauth-redis.md)
   - SaaS app → [examples/user-oauth-mysql.md](examples/user-oauth-mysql.md)
   - Mobile/SPA → [examples/pkce-implementation.md](examples/pkce-implementation.md)
   - Device (TV/kiosk) → [examples/device-flow.md](examples/device-flow.md)

5. **Fix redirect URI issues** → [troubleshooting/redirect-uri-issues.md](troubleshooting/redirect-uri-issues.md)
   - Most common OAuth error: Redirect URI mismatch

6. **Implement token refresh** → [examples/token-refresh.md](examples/token-refresh.md)
   - Automatic middleware pattern
   - Handle refresh token rotation

7. **Troubleshoot errors** → [troubleshooting/common-errors.md](troubleshooting/common-errors.md)
   - Error code tables (4700-4741 range)
   - Quick diagnostic workflow

---

## Documentation Structure

```
oauth/
├── SKILL.md                           # This file - overview and navigation guide
├── RUNBOOK.md                         # 5-minute preflight checks
│
├── concepts/                          # Core OAuth concepts
│   ├── oauth-flows.md                # 4 flows: S2S, User, Device, Chatbot
│   ├── token-lifecycle.md            # Expiration, refresh, revocation
│   ├── pkce.md                       # PKCE security for public clients
│   ├── scopes-architecture.md        # Classic vs Granular scopes
│   └── state-parameter.md            # CSRF protection with state
│
├── examples/                          # Complete working code
│   ├── s2s-oauth-basic.md            # S2S OAuth minimal example
│   ├── s2s-oauth-redis.md            # S2S OAuth with Redis caching (production)
│   ├── user-oauth-basic.md           # User OAuth minimal example
│   ├── user-oauth-mysql.md           # User OAuth with MySQL + encryption (production)
│   ├── device-flow.md                # Device authorization flow
│   ├── pkce-implementation.md        # PKCE for SPAs/mobile apps
│   └── token-refresh.md              # Auto-refresh middleware pattern
│
├── troubleshooting/                   # Problem solving guides
│   ├── common-errors.md              # Error codes 4700-4741
│   ├── redirect-uri-issues.md        # Most common OAuth error
│   ├── token-issues.md               # Expired, revoked, invalid tokens
│   └── scope-issues.md               # Scope mismatch errors
│
└── references/                        # Reference documentation
    ├── oauth-errors.md                # Complete error code reference
    ├── classic-scopes.md              # Classic scope reference
    ├── granular-scopes.md             # Granular scope reference
    └── environment-variables.md       # Standardized .env keys
```

---

## By Use Case

### I want to automate Zoom tasks on my own account
1. [OAuth Flows](concepts/oauth-flows.md#server-to-server-s2s-oauth) - S2S OAuth explained
2. [S2S OAuth Redis](examples/s2s-oauth-redis.md) - Production pattern with Redis caching
3. [Token Lifecycle](concepts/token-lifecycle.md) - 1hr token, no refresh

### I want to build a SaaS app for other Zoom users
1. [OAuth Flows](concepts/oauth-flows.md#user-authorization-oauth) - User OAuth explained
2. [User OAuth MySQL](examples/user-oauth-mysql.md) - Production pattern with encryption
3. [Token Refresh](examples/token-refresh.md) - Automatic refresh middleware
4. [Redirect URI Issues](troubleshooting/redirect-uri-issues.md) - Fix most common error

### I want to build a mobile or SPA app
1. [PKCE](concepts/pkce.md) - Why PKCE is required for public clients
2. [PKCE Implementation](examples/pkce-implementation.md) - Complete code example
3. [State Parameter](concepts/state-parameter.md) - CSRF protection

### I want to build an app for devices without browsers (TV, kiosk)
1. [OAuth Flows](concepts/oauth-flows.md#device-authorization-flow) - Device flow explained
2. [Device Flow Example](examples/device-flow.md) - Complete polling implementation
3. [Common Errors](troubleshooting/common-errors.md) - Device-specific errors

### I'm building a Team Chat bot
1. [OAuth Flows](concepts/oauth-flows.md#client-authorization-chatbot) - Chatbot flow explained
2. [S2S OAuth Basic](examples/s2s-oauth-basic.md) - Similar pattern, different grant type
3. [Scopes Architecture](concepts/scopes-architecture.md) - Chatbot-specific scopes

### I'm getting redirect URI errors (4709)
1. [Redirect URI Issues](troubleshooting/redirect-uri-issues.md) - **START HERE!**
2. [Common Errors](troubleshooting/common-errors.md#4709-redirect-uri-mismatch) - Error details
3. [User OAuth Basic](examples/user-oauth-basic.md) - See correct pattern

### I'm getting token errors (4700-4741)
1. [Token Issues](troubleshooting/token-issues.md) - Diagnostic workflow
2. [Token Lifecycle](concepts/token-lifecycle.md) - Understand expiration
3. [Token Refresh](examples/token-refresh.md) - Implement auto-refresh
4. [Common Errors](troubleshooting/common-errors.md) - Error code tables

### I'm getting scope errors (4711)
1. [Scope Issues](troubleshooting/scope-issues.md) - Mismatch causes
2. [Scopes Architecture](concepts/scopes-architecture.md) - Classic vs Granular
3. [Classic Scopes](references/classic-scopes.md) - Complete scope reference
4. [Granular Scopes](references/granular-scopes.md) - Granular scope reference

### I need to refresh tokens
1. [Token Lifecycle](concepts/token-lifecycle.md#refresh-strategy) - When to refresh
2. [Token Refresh](examples/token-refresh.md) - Middleware pattern
3. [Token Issues](troubleshooting/token-issues.md#refresh-token-problems) - Common mistakes

### I want to understand the difference between Classic and Granular scopes
1. [Scopes Architecture](concepts/scopes-architecture.md) - **Complete comparison**
2. [Classic Scopes](references/classic-scopes.md) - `resource:level` format
3. [Granular Scopes](references/granular-scopes.md) - `service:action:data_claim:access` format

### I need to secure my OAuth implementation
1. [PKCE](concepts/pkce.md) - Public client security
2. [State Parameter](concepts/state-parameter.md) - CSRF protection
3. [User OAuth MySQL](examples/user-oauth-mysql.md#token-encryption) - Token encryption at rest

### I want to migrate from JWT app to S2S OAuth
1. [S2S OAuth Redis](examples/s2s-oauth-redis.md) - Modern replacement
2. [Token Lifecycle](concepts/token-lifecycle.md) - Different token behavior

> **Note**: JWT App Type was deprecated in June 2023. Migrate to S2S OAuth for server-to-server automation.

---

## Most Critical Documents

### 1. OAuth Flows (DECISION DOCUMENT)
**[concepts/oauth-flows.md](concepts/oauth-flows.md)**

Understand which of the 4 flows to use:
- **S2S OAuth**: Backend automation (your account)
- **User OAuth**: SaaS apps (users authorize you)
- **Device Flow**: Devices without browsers
- **Chatbot**: Team Chat bots only

### 2. Token Lifecycle (MOST COMMON ISSUE)
**[concepts/token-lifecycle.md](concepts/token-lifecycle.md)**

99% of OAuth issues stem from misunderstanding:
- Token expiration (1 hour for all flows)
- Refresh token rotation (must save new refresh token)
- Revocation behavior (invalidates all tokens)

### 3. Redirect URI Issues (MOST COMMON ERROR)
**[troubleshooting/redirect-uri-issues.md](troubleshooting/redirect-uri-issues.md)**

Error 4709 ("Redirect URI mismatch") is the #1 OAuth error.
The `redirect_uri` you send must match the configured value EXACTLY (including trailing slash and http vs https).
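
A startup check can catch a mismatch before users hit 4709. A minimal sketch that compares the raw strings and names the first difference it finds; `explainRedirectMismatch` and the example URLs are hypothetical, and the registered value is assumed to be copied from the app's Marketplace settings.

```javascript
// Hypothetical helper: returns null on an exact match, otherwise a short reason.
function explainRedirectMismatch(registered, sent) {
  if (registered === sent) return null; // only an identical string passes

  const a = new URL(registered);
  const b = new URL(sent);
  if (a.protocol !== b.protocol) return 'protocol differs';
  if (a.hostname !== b.hostname) return 'host differs';
  if (a.port !== b.port) return 'port differs';

  const trimSlash = (value) => value.replace(/\/$/, '');
  if (trimSlash(registered) === trimSlash(sent)) return 'trailing slash differs';
  return 'path, query, or formatting differs';
}

console.log(
  explainRedirectMismatch('https://example.com/callback', 'https://example.com/callback/')
); // trailing slash differs
```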

---

## Key Learnings

### Critical Discoveries

1. **Refresh Token Rotation**
   - Each refresh returns a NEW refresh token
   - Old refresh token becomes invalid
   - Failure to save new token causes 4735 errors
   - See: [Token Refresh](examples/token-refresh.md)

2. **Cache S2S Tokens, Persist User Tokens**
   - S2S: Single token for entire account → Redis (ephemeral)
   - User: Per-user tokens → Database (persistent)
   - See: [S2S OAuth Redis](examples/s2s-oauth-redis.md) vs [User OAuth MySQL](examples/user-oauth-mysql.md)

3. **Redirect URI Must Match EXACTLY**
   - Trailing slash matters: `/callback` ≠ `/callback/`
   - Protocol matters: `http://` ≠ `https://`
   - Port matters: `:3000` ≠ `:3001`
   - See: [Redirect URI Issues](troubleshooting/redirect-uri-issues.md)

4. **PKCE Required for Public Clients**
   - Mobile apps CANNOT keep secrets
   - SPAs CANNOT keep secrets
   - PKCE prevents authorization code interception
   - See: [PKCE](concepts/pkce.md)

5. **State Parameter Prevents CSRF**
   - Generate random state before redirect
   - Store in session
   - Verify on callback
   - See: [State Parameter](concepts/state-parameter.md)

6. **Token Storage Must Be Encrypted**
   - NEVER store tokens in plain text
   - Use AES-256 minimum
   - See: [User OAuth MySQL](examples/user-oauth-mysql.md#token-encryption)

7. **JWT App Type is Deprecated (June 2023)**
   - No new JWT apps can be created
   - Existing apps still work but will eventually be sunset
   - Migrate to S2S OAuth or User OAuth

8. **Scope Levels Determine Authorization Requirements**
   - No suffix (user-level): Any user can authorize
   - `:admin`: Requires admin role
   - `:master`: Requires account owner (multi-account)
   - See: [Scopes Architecture](concepts/scopes-architecture.md)

9. **Authorization Codes Expire in 5 Minutes**
   - Exchange code for token immediately
   - Don't cache authorization codes
   - See: [Token Lifecycle](concepts/token-lifecycle.md#authorization-code-expiration)

10. **Device Flow Requires Polling**
    - Poll at the interval returned by `/oauth/devicecode` (usually 5s)
    - Handle `authorization_pending`, `slow_down`, `expired_token`
    - See: [Device Flow](examples/device-flow.md)
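
The token storage rule (item 6) can be sketched with AES-256-GCM from Node's built-in `crypto` module. The GCM mode, the `iv | tag | ciphertext` layout, and the function names are illustrative assumptions; in production the 32-byte key would come from a secret manager rather than being generated at startup.

```javascript
const { randomBytes, createCipheriv, createDecipheriv } = require('node:crypto');

const IV_BYTES = 12; // standard GCM nonce size
const TAG_BYTES = 16; // default GCM authentication tag size

// Hypothetical helper: returns base64(iv | tag | ciphertext)
function encryptToken(token, key) {
  const iv = randomBytes(IV_BYTES); // fresh IV for every encryption
  const cipher = createCipheriv('aes-256-gcm', key, iv);
  const ciphertext = Buffer.concat([cipher.update(token, 'utf8'), cipher.final()]);
  return Buffer.concat([iv, cipher.getAuthTag(), ciphertext]).toString('base64');
}

// Hypothetical helper: throws if the key is wrong or the data was modified
function decryptToken(stored, key) {
  const data = Buffer.from(stored, 'base64');
  const decipher = createDecipheriv('aes-256-gcm', key, data.subarray(0, IV_BYTES));
  decipher.setAuthTag(data.subarray(IV_BYTES, IV_BYTES + TAG_BYTES));
  const ciphertext = data.subarray(IV_BYTES + TAG_BYTES);
  return Buffer.concat([decipher.update(ciphertext), decipher.final()]).toString('utf8');
}

const key = randomBytes(32); // demo only: load a persistent key in real use
console.log(decryptToken(encryptToken('refresh-token', key), key)); // refresh-token
```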

---

## Quick Reference: Common Questions

### "Which OAuth flow should I use?"
→ [OAuth Flows](concepts/oauth-flows.md)

### "Redirect URI mismatch error (4709)"
→ [Redirect URI Issues](troubleshooting/redirect-uri-issues.md)

### "Token expired or invalid"
→ [Token Issues](troubleshooting/token-issues.md)

### "Refresh token invalid (4735)"
→ [Token Refresh](examples/token-refresh.md) - Must save new refresh token

### "Scope mismatch error (4711)"
→ [Scope Issues](troubleshooting/scope-issues.md)

### "How do I secure my OAuth app?"
→ [PKCE](concepts/pkce.md) + [State Parameter](concepts/state-parameter.md)

### "How do I implement auto-refresh?"
→ [Token Refresh](examples/token-refresh.md)

### "What's the difference between Classic and Granular scopes?"
→ [Scopes Architecture](concepts/scopes-architecture.md)

### "What error code means what?"
→ [Common Errors](troubleshooting/common-errors.md)

---

## Document Version

Based on **Zoom OAuth API v2** (2024+)

**Deprecated:** JWT App Type (June 2023)

---

**Happy coding!**

Remember: Start with [OAuth Flows](concepts/oauth-flows.md) to understand which flow fits your use case!

## Environment Variables

- See [references/environment-variables.md](references/environment-variables.md) for standardized `.env` keys and where to find each value.
