# Zoom OAuth Flows

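Zoom supports four OAuth 2.0 flows. This guide helps you choose the right one and understand how each works.

Keep these two endpoints apart: User OAuth sends the browser to the authorization URL, and every flow obtains its tokens from the token URL.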
- Authorization URL: `https://zoom.us/oauth/authorize`
- Token URL: `https://zoom.us/oauth/token`

## Quick Decision Matrix

| Your Scenario | Flow | Grant Type |
|---------------|------|------------|
| Backend automation on **your own account** | S2S OAuth | `account_credentials` |
| SaaS app for **other Zoom users** | User OAuth | `authorization_code` |
| Device without browser (TV, kiosk, IoT) | Device Flow | `urn:ietf:params:oauth:grant-type:device_code` |
| **Team Chat bot only** | Chatbot | `client_credentials` |
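
The matrix can be read as a short decision procedure. This is a minimal sketch, assuming an app needs exactly one flow; `chooseFlow` and its option names are hypothetical and not part of any Zoom SDK.

```javascript
// Hypothetical helper: maps an app's situation to a row of the decision matrix.
const chooseFlow = ({
  chatbotOnly = false,         // Team Chat bot and nothing else
  onBrowserlessDevice = false, // TV, kiosk, IoT
  actsForOtherUsers = false    // SaaS app used by other Zoom users
} = {}) => {
  if (chatbotOnly) {
    return { flow: 'Chatbot', grantType: 'client_credentials' };
  }
  if (onBrowserlessDevice) {
    return {
      flow: 'Device Flow',
      grantType: 'urn:ietf:params:oauth:grant-type:device_code'
    };
  }
  if (actsForOtherUsers) {
    return { flow: 'User OAuth', grantType: 'authorization_code' };
  }
  // Default: backend automation on your own account
  return { flow: 'S2S OAuth', grantType: 'account_credentials' };
};
```

The device check runs before the user check because both flows act for a user; the missing browser is what separates them.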

## Two-Legged vs Three-Legged

| Type | User Involved? | Zoom Flows |
|------|----------------|------------|
| **Two-legged** | No (app acts on its own) | S2S OAuth, Chatbot |
| **Three-legged** | Yes (user authorizes app) | User OAuth, Device Flow |

---

## 1. Server-to-Server (S2S) OAuth

**When to use:**
- Backend automation on your own Zoom account
- No end-user interaction needed
- Account-wide API access

**Grant type:** `account_credentials`

**Token lifetime:**
- Access token: 1 hour
- Refresh token: None (request new token when expired)

**Credentials required:**
- Account ID
- Client ID
- Client Secret

### Flow Diagram

```
┌──────────────┐                                    ┌──────────────┐
│  Your App    │                                    │  Zoom OAuth  │
│  (Backend)   │                                    │    Server    │
└──────┬───────┘                                    └──────┬───────┘
       │                                                   │
       │  POST /oauth/token                                │
       │  grant_type=account_credentials                   │
       │  account_id={ACCOUNT_ID}                          │
       │  Authorization: Basic {CLIENT_ID:CLIENT_SECRET}   │
       │──────────────────────────────────────────────────>│
       │                                                   │
       │                                                   │ Validate
       │                                                   │ credentials
       │                                                   │
       │  { access_token, expires_in, scope }              │
       │<──────────────────────────────────────────────────│
       │                                                   │
       │  API Requests with Bearer token                   │
       │  (valid for 1 hour)                               │
       │                                                   │
```
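
`Basic {CLIENT_ID:CLIENT_SECRET}` in the diagram is shorthand: the joined string is Base64-encoded before it is sent. The sketch below builds the request parts without sending them; `basicAuthHeader`, `buildS2STokenRequest`, and the sample credentials are hypothetical.

```javascript
// Hypothetical helper: HTTP Basic auth is "Basic " + base64("id:secret").
const basicAuthHeader = (clientId, clientSecret) =>
  `Basic ${Buffer.from(`${clientId}:${clientSecret}`).toString('base64')}`;

// Hypothetical helper: assembles the S2S token request shown in the diagram.
const buildS2STokenRequest = ({ accountId, clientId, clientSecret }) => ({
  url: 'https://zoom.us/oauth/token',
  method: 'POST',
  headers: {
    'Authorization': basicAuthHeader(clientId, clientSecret),
    'Content-Type': 'application/x-www-form-urlencoded'
  },
  // URLSearchParams produces a form-encoded body
  body: new URLSearchParams({
    grant_type: 'account_credentials',
    account_id: accountId
  }).toString()
});

console.log(basicAuthHeader('id', 'secret')); // Basic aWQ6c2VjcmV0
```

Base64 is an encoding, not encryption, so treat the header value as a secret and keep it out of logs.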

### Implementation

```javascript
const axios = require('axios');
const qs = require('query-string');

const getToken = async () => {
  const response = await axios.post(
    'https://zoom.us/oauth/token',
    qs.stringify({
      grant_type: 'account_credentials',
      account_id: process.env.ZOOM_ACCOUNT_ID
    }),
    {
      headers: {
        'Authorization': `Basic ${Buffer.from(
          `${process.env.ZOOM_CLIENT_ID}:${process.env.ZOOM_CLIENT_SECRET}`
        ).toString('base64')}`,
        'Content-Type': 'application/x-www-form-urlencoded'
      }
    }
  );

  return response.data; // { access_token, expires_in, scope, token_type }
};
```

### Key Points

- ✅ **Simple:** No redirect URIs, no user interaction
- ✅ **Secure:** Credentials stay server-side only
- ✅ **Account-wide:** A single token covers all account operations
- ⚠️ **No refresh token:** Request a new token when the current one expires (cache it with a TTL)
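
One way to cache with a TTL is to derive it from `expires_in`. This is a minimal in-memory sketch for a single process; `createTokenCache`, the 60-second safety margin, and the injectable clock are assumptions made for illustration.

```javascript
// Hypothetical helper: wraps a token fetcher and reuses its result until near expiry.
// skewMs (assumed 60s) renews early so a token does not expire mid-request.
const createTokenCache = (fetchToken, { skewMs = 60000, now = Date.now } = {}) => {
  let cached = null;  // { token, expiresAt }
  let pending = null; // in-flight request shared by concurrent callers

  return async () => {
    if (cached && now() < cached.expiresAt) {
      return cached.token;
    }
    if (!pending) {
      pending = fetchToken()
        .then(({ access_token, expires_in }) => {
          // expires_in is in seconds
          cached = {
            token: access_token,
            expiresAt: now() + expires_in * 1000 - skewMs
          };
          return access_token;
        })
        .finally(() => {
          pending = null; // allow the next renewal, or a retry after failure
        });
    }
    return pending;
  };
};
```

Usage: `const getCachedToken = createTokenCache(getToken);`. With several processes, a shared store such as Redis would replace the `cached` variable.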

---

## 2. User Authorization OAuth

**When to use:**
- Building a SaaS app for other Zoom users
- Users authorize your app to act on their behalf
- Need per-user access control

**Grant type:** `authorization_code`

**Token lifetime:**
- Access token: 1 hour
- Refresh token: lifetime varies; ~90 days is common for some user-based flows (treat as changeable behavior)

**Credentials required:**
- Client ID
- Client Secret
- Redirect URI (must match marketplace app config)
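
A startup check can catch a redirect URI mismatch before a user hits it. This is a sketch, assuming you keep a local copy of the URIs registered in the marketplace app; `assertRedirectRegistered` and the `example.com` URI are hypothetical.

```javascript
// Hypothetical helper: compares raw strings, so protocol, port, and trailing slash all count.
const assertRedirectRegistered = (configuredUri, registeredUris) => {
  if (!registeredUris.includes(configuredUri)) {
    throw new Error(`Redirect URI is not registered: ${configuredUri}`);
  }
  return configuredUri;
};

// Assumed local copy of the marketplace app config
const registeredUris = ['https://example.com/callback'];

assertRedirectRegistered('https://example.com/callback', registeredUris);
```

The comparison deliberately avoids `new URL()`, which normalizes its input (for example, it drops a default `:443` port) and could hide a mismatch.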

### Flow Diagram

```
┌────────┐           ┌──────────────┐           ┌──────────────┐           ┌──────────────┐
│  User  │           │  Your App    │           │  Zoom OAuth  │           │  Zoom API    │
│Browser │           │   (Server)   │           │    Server    │           │    Server    │
└────┬───┘           └──────┬───────┘           └──────┬───────┘           └──────┬───────┘
     │                      │                          │                          │
     │  1. Click "Add App"  │                          │                          │
     │─────────────────────>│                          │                          │
     │                      │                          │                          │
     │  2. Redirect to authorize                       │                          │
     │  https://zoom.us/oauth/authorize?               │                          │
     │    client_id={ID}                               │                          │
     │    redirect_uri={URI}                           │                          │
     │    response_type=code                           │                          │
     │    state={RANDOM}                               │                          │
     │<─────────────────────│                          │                          │
     │                      │                          │                          │
     │  3. User sees "Allow" page                      │                          │
     │────────────────────────────────────────────────>│                          │
     │                      │                          │                          │
     │  4. User clicks "Allow"                         │                          │
     │────────────────────────────────────────────────>│                          │
     │                      │                          │                          │
     │  5. Redirect to callback                        │                          │
     │  {REDIRECT_URI}?code={CODE}&state={STATE}       │                          │
     │<────────────────────────────────────────────────│                          │
     │                      │                          │                          │
     │  6. Send code to app │                          │                          │
     │─────────────────────>│                          │                          │
     │                      │                          │                          │
     │                      │  7. Exchange code for token                         │
     │                      │  POST /oauth/token                                  │
     │                      │  grant_type=authorization_code                      │
     │                      │  code={CODE}                                        │
     │                      │  redirect_uri={URI}                                 │
     │                      │  Authorization: Basic {CLIENT_ID:CLIENT_SECRET}     │
     │                      │─────────────────────────>│                          │
     │                      │                          │                          │
     │                      │  8. Return tokens        │                          │
     │                      │  { access_token, refresh_token, expires_in }        │
     │                      │<─────────────────────────│                          │
     │                      │                          │                          │
     │                      │  9. Store tokens (encrypted)                        │
     │                      │  per user                │                          │
     │                      │                          │                          │
     │                      │  10. API requests                                   │
     │                      │  Authorization: Bearer {ACCESS_TOKEN}               │
     │                      │────────────────────────────────────────────────────>│
```
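
Step 10 switches from Basic auth to a Bearer token. A minimal sketch, assuming Node.js 18+ (global `fetch`) and `https://api.zoom.us/v2` as the API base URL; `callZoomApi` and its `fetchImpl` parameter are hypothetical.

```javascript
// Assumed API base URL; check it against the Zoom API reference.
const API_BASE = 'https://api.zoom.us/v2';

// Hypothetical helper: GET request authorized with the user's access token.
const callZoomApi = async (path, accessToken, fetchImpl = fetch) => {
  const response = await fetchImpl(`${API_BASE}${path}`, {
    headers: { 'Authorization': `Bearer ${accessToken}` }
  });

  if (!response.ok) {
    // Expose the status so callers can react, e.g. refresh the token on 401
    const error = new Error(`Zoom API request failed: ${response.status}`);
    error.status = response.status;
    throw error;
  }
  return response.json();
};
```

The client secret never appears here: it goes only to the OAuth server, while the API server sees just the access token.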

### Implementation

#### Step 1: Redirect to Authorization

```javascript
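const express = require('express');
const session = require('express-session');
const crypto = require('crypto');

const app = express();

// req.session needs session middleware; SESSION_SECRET is an assumed env var name
app.use(session({ secret: process.env.SESSION_SECRET, resave: false, saveUninitialized: false }));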

app.get('/auth', (req, res) => {
  const state = crypto.randomBytes(16).toString('hex');
  req.session.oauthState = state; // Store for verification

  const authURL = new URL('https://zoom.us/oauth/authorize');
  authURL.searchParams.set('response_type', 'code');
  authURL.searchParams.set('client_id', process.env.ZOOM_CLIENT_ID);
  authURL.searchParams.set('redirect_uri', process.env.ZOOM_REDIRECT_URL);
  authURL.searchParams.set('state', state);

  res.redirect(authURL.toString());
});
```

#### Step 2: Handle Callback and Exchange Code

```javascript
app.get('/callback', async (req, res) => {
  const { code, state } = req.query;

  // Verify state to prevent CSRF
  if (state !== req.session.oauthState) {
    return res.status(403).send('Invalid state parameter');
  }

  try {
    const response = await axios.post(
      'https://zoom.us/oauth/token',
      qs.stringify({
        grant_type: 'authorization_code',
        code: code,
        redirect_uri: process.env.ZOOM_REDIRECT_URL
      }),
      {
        headers: {
          'Authorization': `Basic ${Buffer.from(
            `${process.env.ZOOM_CLIENT_ID}:${process.env.ZOOM_CLIENT_SECRET}`
          ).toString('base64')}`,
          'Content-Type': 'application/x-www-form-urlencoded'
        }
      }
    );

    const { access_token, refresh_token } = response.data;

    // Store tokens encrypted, per user (saveUserTokens and session.userId are app-defined)
    await saveUserTokens(req.session.userId, {
      access_token,
      refresh_token
    });

    res.send('Authorization successful!');
  } catch (error) {
    res.status(500).send('Token exchange failed');
  }
});
```
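
`saveUserTokens` is left to your app, but it should encrypt before writing. One possible approach is AES-256-GCM from Node's `crypto` module; the cipher choice, the blob layout, and the `encryptTokens`/`decryptTokens` names are assumptions, not Zoom requirements.

```javascript
const crypto = require('crypto');

const IV_BYTES = 12;  // Standard nonce size for GCM
const TAG_BYTES = 16; // Default GCM authentication tag size

// Hypothetical helper: returns base64(iv | tag | ciphertext). key must be 32 bytes.
const encryptTokens = (tokens, key) => {
  const iv = crypto.randomBytes(IV_BYTES); // Fresh nonce for every encryption
  const cipher = crypto.createCipheriv('aes-256-gcm', key, iv);
  const ciphertext = Buffer.concat([
    cipher.update(JSON.stringify(tokens), 'utf8'),
    cipher.final()
  ]);
  return Buffer.concat([iv, cipher.getAuthTag(), ciphertext]).toString('base64');
};

// Hypothetical helper: throws if the key is wrong or the blob was modified.
const decryptTokens = (blob, key) => {
  const raw = Buffer.from(blob, 'base64');
  const decipher = crypto.createDecipheriv('aes-256-gcm', key, raw.subarray(0, IV_BYTES));
  decipher.setAuthTag(raw.subarray(IV_BYTES, IV_BYTES + TAG_BYTES));
  const plaintext = Buffer.concat([
    decipher.update(raw.subarray(IV_BYTES + TAG_BYTES)),
    decipher.final()
  ]);
  return JSON.parse(plaintext.toString('utf8'));
};
```

Keep the key outside the database that holds the blobs, so a leaked database dump alone does not expose the tokens.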

### Key Points

✅ **User-controlled:** Users authorize access to their own account
✅ **Per-user tokens:** Each user gets their own access/refresh tokens
✅ **Refresh support:** Tokens can be refreshed while the refresh token remains valid (lifetime varies; ~90 days is common)
⚠️ **Redirect URI must match exactly:** Including trailing slash, protocol, port
⚠️ **State parameter required:** Prevent CSRF attacks
⚠️ **Authorization code expires in 5 minutes:** Exchange immediately
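
Refreshing reuses the token URL with a different grant. A minimal sketch, assuming the standard `refresh_token` grant from RFC 6749 section 6 and Node.js 18+ (global `fetch`); `refreshTokens` and its parameters are hypothetical.

```javascript
// Hypothetical helper: trades a refresh token for a new access token.
const refreshTokens = async ({ refreshToken, clientId, clientSecret }, fetchImpl = fetch) => {
  const credentials = Buffer.from(`${clientId}:${clientSecret}`).toString('base64');

  const response = await fetchImpl('https://zoom.us/oauth/token', {
    method: 'POST',
    headers: {
      'Authorization': `Basic ${credentials}`,
      'Content-Type': 'application/x-www-form-urlencoded'
    },
    body: new URLSearchParams({
      grant_type: 'refresh_token', // Assumed: standard RFC 6749 grant name
      refresh_token: refreshToken
    }).toString()
  });

  if (!response.ok) {
    throw new Error(`Token refresh failed: ${response.status}`);
  }

  const data = await response.json();
  return {
    access_token: data.access_token,
    // Prefer a newly issued refresh token; keep the old one only if none is returned
    refresh_token: data.refresh_token ?? refreshToken,
    expires_in: data.expires_in
  };
};
```

Persist the returned `refresh_token` right away: RFC 6749 requires the client to discard the old one whenever the server issues a replacement.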

---

## 3. Device Authorization Flow

**When to use:**
- Devices without a browser (smart TVs, kiosks, IoT devices)
- Devices with limited input capabilities
- User authorizes on a separate device (phone/computer)

**Grant type:** `urn:ietf:params:oauth:grant-type:device_code`

**Token lifetime:**
- Access token: 1 hour
- Refresh token: lifetime varies; ~90 days is common for some user-based flows (treat as changeable behavior)

**Credentials required:**
- Client ID
- Client Secret

### Flow Diagram

```
┌────────────┐           ┌──────────────┐           ┌────────────┐
│  Device    │           │  Zoom OAuth  │           │User's Phone│
│ (TV/Kiosk) │           │    Server    │           │ / Computer │
└──────┬─────┘           └──────┬───────┘           └─────┬──────┘
       │                        │                         │
       │  1. POST /oauth/devicecode                       │
       │  client_id={CLIENT_ID}                           │
       │───────────────────────>│                         │
       │                        │                         │
       │  2. Return codes and polling interval            │
       │  { device_code, user_code,                       │
       │    verification_uri, expires_in, interval }      │
       │<───────────────────────│                         │
       │                        │                         │
       │  3. Display to user:   │                         │
       │  "Go to {verification_uri}"                      │
       │  "Enter code: {user_code}"                       │
       │                        │                         │
       │                        │  4. User visits URL     │
       │                        │  and enters user_code   │
       │                        │<────────────────────────│
       │                        │                         │
       │                        │  5. User clicks "Allow" │
       │                        │<────────────────────────│
       │                        │                         │
       │  6. Poll for token (every {interval} seconds)    │
       │  POST /oauth/token                               │
       │  grant_type=                                     │
       │    urn:ietf:params:oauth:grant-type:device_code  │
       │  device_code={DEVICE_CODE}                       │
       │───────────────────────>│                         │
       │                        │                         │
       │  7. Response (repeat until success or timeout)   │
       │  - authorization_pending (keep polling)          │
       │  - slow_down (increase interval)                 │
       │  - access_denied (user declined, stop)           │
       │  - expired_token (restart flow)                  │
       │  - { access_token, refresh_token } (success!)    │
       │<───────────────────────│                         │
```

### Implementation

#### Step 1: Request Device Code

```javascript
const requestDeviceCode = async () => {
  const response = await axios.post(
    'https://zoom.us/oauth/devicecode',
    qs.stringify({
      client_id: process.env.ZOOM_CLIENT_ID
    }),
    {
      headers: {
        'Content-Type': 'application/x-www-form-urlencoded'
      }
    }
  );

  return response.data;
  /*
  {
    device_code: "GmRhmhcxhwAzkoEqiMEg_DnyEysNmsh6JCl-fNkAghaUg",
    user_code: "ABC-DEF",
    verification_uri: "https://zoom.us/activate",
    expires_in: 900, // 15 minutes
    interval: 5 // Poll every 5 seconds
  }
  */
};
```

#### Step 2: Display User Code

```javascript
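// Wrapped in an async function: CommonJS modules do not allow top-level await
const displayUserCode = async () => {
  const { device_code, user_code, verification_uri, interval } = await requestDeviceCode();

  console.log(`\nGo to: ${verification_uri}`);
  console.log(`Enter code: ${user_code}\n`);
  return { device_code, interval }; // Inputs for polling
};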
```

#### Step 3: Poll for Token

```javascript
const pollForToken = async (device_code, interval) => {
  const pollInterval = interval * 1000; // Convert to milliseconds
  let currentInterval = pollInterval;

  return new Promise((resolve, reject) => {
    const poll = async () => {
      try {
        const response = await axios.post(
          'https://zoom.us/oauth/token',
          qs.stringify({
            grant_type: 'urn:ietf:params:oauth:grant-type:device_code',
            device_code: device_code
          }),
          {
            headers: {
              'Authorization': `Basic ${Buffer.from(
                `${process.env.ZOOM_CLIENT_ID}:${process.env.ZOOM_CLIENT_SECRET}`
              ).toString('base64')}`,
              'Content-Type': 'application/x-www-form-urlencoded'
            }
          }
        );

        // Success! Got tokens
        resolve(response.data);

      } catch (error) {
        const errorCode = error.response?.data?.error;

        if (errorCode === 'authorization_pending') {
          // User hasn't authorized yet, keep polling
          setTimeout(poll, currentInterval);

        } else if (errorCode === 'slow_down') {
          // Zoom wants us to slow down, increase interval by 5s
          currentInterval += 5000;
          setTimeout(poll, currentInterval);

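        } else if (errorCode === 'expired_token') {
          // Device code expired (15 minutes), restart flow
          reject(new Error('Device code expired. Please restart authorization.'));

        } else if (errorCode === 'access_denied') {
          // User declined the request (RFC 8628 error code), stop polling
          reject(new Error('Authorization was denied by the user.'));

        } else {
          // Network failure or unexpected error code, stop polling
          reject(error);
        }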
      }
    };

    // Start polling
    poll();
  });
};
```

### Key Points

- ✅ **No browser required on the device:** The user authorizes on a separate device
- ✅ **Simple user experience:** The user only enters a short code
- ✅ **Polling-based:** The device polls until the user authorizes
- ⚠️ **Must be enabled in app settings:** Turn on the "Use App on Device" option
- ⚠️ **Device code expires in 15 minutes:** The user must finish authorizing within that window
- ⚠️ **Respect the polling interval:** Returned by the `/oauth/devicecode` endpoint (usually 5s)
- ⚠️ **Handle `slow_down`:** Increase the interval by 5s when requested
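
The expiry, interval, and `slow_down` rules can be isolated in a pure function, which makes them easy to test without network calls. This is a sketch, assuming the caller derives `remainingMs` from `expires_in`; `nextPollStep` and its action names are hypothetical.

```javascript
// Hypothetical helper: decides what to do after a failed poll.
// intervalMs is the current wait; remainingMs is the time left on the device code.
const nextPollStep = (errorCode, intervalMs, remainingMs) => {
  if (errorCode === 'authorization_pending' || errorCode === 'slow_down') {
    // slow_down adds 5 seconds to this wait and to all later ones
    const nextMs = errorCode === 'slow_down' ? intervalMs + 5000 : intervalMs;

    // No point waiting if the device code expires before the next poll
    return nextMs < remainingMs
      ? { action: 'wait', intervalMs: nextMs }
      : { action: 'restart' };
  }
  if (errorCode === 'expired_token') {
    return { action: 'restart' };
  }
  // Any other error ends polling
  return { action: 'stop' };
};
```

The caller feeds the returned `intervalMs` into the next call, so repeated `slow_down` responses accumulate.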

---

## 4. Client Authorization (Chatbot)

**When to use:**
- Building a Team Chat bot only
- App needs the `imchat:bot` scope
- No user interaction or account ID involved (one credential fewer than S2S OAuth)

**Grant type:** `client_credentials`

**Token lifetime:**
- Access token: 1 hour
- Refresh token: None (request new token when expired)

**Credentials required:**
- Client ID
- Client Secret

### Flow Diagram

```
┌──────────────┐                                    ┌──────────────┐
│ Chatbot App  │                                    │  Zoom OAuth  │
│  (Backend)   │                                    │    Server    │
└──────┬───────┘                                    └──────┬───────┘
       │                                                   │
       │  POST /oauth/token                                │
       │  grant_type=client_credentials                    │
       │  Authorization: Basic {CLIENT_ID:CLIENT_SECRET}   │
       │──────────────────────────────────────────────────>│
       │                                                   │
       │  { access_token, expires_in, scope }              │
       │<──────────────────────────────────────────────────│
       │                                                   │
       │  Chatbot API Requests with Bearer token           │
       │  (valid for 1 hour)                               │
       │                                                   │
```

### Implementation

```javascript
const axios = require('axios');
const qs = require('query-string');

const getChatbotToken = async () => {
  const response = await axios.post(
    'https://zoom.us/oauth/token',
    qs.stringify({
      grant_type: 'client_credentials'
    }),
    {
      headers: {
        'Authorization': `Basic ${Buffer.from(
          `${process.env.ZOOM_CLIENT_ID}:${process.env.ZOOM_CLIENT_SECRET}`
        ).toString('base64')}`,
        'Content-Type': 'application/x-www-form-urlencoded'
      }
    }
  );

  return response.data; // { access_token, expires_in, scope, token_type }
};
```

### Key Points

- ✅ **Simplest flow:** Request a token with only the client ID and secret
- ✅ **Chatbot-specific:** Limited to Team Chat bot operations
- ⚠️ **No refresh token:** Request a new token when the current one expires
- ⚠️ **Limited scope:** Primarily `imchat:bot`
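
Because the token response includes `scope`, the bot can fail fast when it is misconfigured. A minimal sketch, assuming `scope` is a space-delimited string as defined in RFC 6749; `requireScope` is hypothetical.

```javascript
// Hypothetical helper: returns the access token only if the scope was granted.
const requireScope = (tokenResponse, requiredScope) => {
  // Assumed format: space-delimited list (RFC 6749, section 3.3)
  const granted = (tokenResponse.scope ?? '').split(' ').filter(Boolean);

  if (!granted.includes(requiredScope)) {
    throw new Error(`Token is missing required scope: ${requiredScope}`);
  }
  return tokenResponse.access_token;
};
```

Usage inside an async function: `requireScope(await getChatbotToken(), 'imchat:bot')`.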

---

## Comparison Table

| Feature | S2S OAuth | User OAuth | Device Flow | Chatbot |
|---------|-----------|------------|-------------|---------|
| **Grant Type** | `account_credentials` | `authorization_code` | `urn:ietf:params:oauth:grant-type:device_code` | `client_credentials` |
| **User Interaction** | No | Yes (browser) | Yes (separate device) | No |
| **Access Token Lifetime** | 1 hour | 1 hour | 1 hour | 1 hour |
| **Refresh Token** | ❌ None | ✅ ~90 days (commonly) | ✅ ~90 days (commonly) | ❌ None |
| **Redirect URI** | ❌ Not needed | ✅ Required | ❌ Not needed | ❌ Not needed |
| **PKCE Support** | ❌ N/A | ✅ Optional | ❌ N/A | ❌ N/A |
| **State Parameter** | ❌ N/A | ✅ Recommended | ❌ N/A | ❌ N/A |
| **Account Access** | Account-wide | Per-user | Per-user | Account-wide |
| **Token Storage** | Redis (ephemeral) | Database (persistent) | Database (persistent) | Redis (ephemeral) |
| **Use Case** | Backend automation | SaaS apps | TV/kiosk apps | Chat bots |
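
PKCE, optional for User OAuth, binds the authorization request to the token exchange with a one-time secret. A minimal sketch of the `S256` method from RFC 7636; `toChallenge` and `createPkcePair` are hypothetical helper names.

```javascript
const crypto = require('crypto');

// S256: challenge = base64url(SHA-256(verifier)), without padding
const toChallenge = (verifier) =>
  crypto.createHash('sha256').update(verifier).digest('base64url');

// Hypothetical helper: creates a fresh pair for one authorization attempt.
const createPkcePair = () => {
  // 32 random bytes encode to 43 characters, the minimum verifier length
  const verifier = crypto.randomBytes(32).toString('base64url');
  return { verifier, challenge: toChallenge(verifier) };
};
```

Per RFC 7636, the app sends `code_challenge` and `code_challenge_method=S256` with the authorization request, keeps the verifier, and sends it as `code_verifier` with the token request.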

---

## OAuth 2.0 Standards

Zoom OAuth builds on these RFCs (`account_credentials` is a Zoom-specific grant type that none of them defines):

- **RFC 6749**: OAuth 2.0 Authorization Framework
  - https://datatracker.ietf.org/doc/html/rfc6749

- **RFC 7636**: PKCE (Proof Key for Code Exchange)
  - https://datatracker.ietf.org/doc/html/rfc7636

- **RFC 8628**: Device Authorization Grant
  - https://datatracker.ietf.org/doc/html/rfc8628

---

## Next Steps

- **Understand token lifecycle** → [token-lifecycle.md](token-lifecycle.md)
- **Learn about PKCE** → [pkce.md](pkce.md)
- **Implement your flow:**
  - S2S → [../examples/s2s-oauth-redis.md](../examples/s2s-oauth-redis.md)
  - User → [../examples/user-oauth-mysql.md](../examples/user-oauth-mysql.md)
  - Device → [../examples/device-flow.md](../examples/device-flow.md)
