# PKCE (Proof Key for Code Exchange)

PKCE (pronounced "pixy") is a security extension to OAuth 2.0 for public clients that cannot securely store a client secret.

## When PKCE is Required

| Client Type | Can Store Secrets? | PKCE Required? | Examples |
|-------------|-------------------|----------------|----------|
| **Confidential** | ✅ Yes (server-side) | ❌ Optional | Backend servers, traditional web apps |
| **Public** | ❌ No (client-side) | ✅ **Required** | Mobile apps, SPAs, desktop apps |

### Why Public Clients Can't Keep Secrets

```javascript
// ❌ INSECURE: Client secret embedded in mobile/SPA code
const CLIENT_SECRET = "abc123"; // Anyone can decompile/inspect and find this!

// Attacker can:
// 1. Extract CLIENT_SECRET from app
// 2. Intercept authorization code
// 3. Exchange code for tokens using stolen secret
```

## How PKCE Works

PKCE prevents authorization code interception attacks **without requiring a client secret**.

### Flow Diagram

```
┌─────────────┐                 ┌──────────────┐                 ┌──────────────┐
│ Mobile App  │                 │ Zoom OAuth   │                 │   Attacker   │
│  (Public)   │                 │   Server     │                 │(Intercepting)│
└──────┬──────┘                 └──────┬───────┘                 └──────┬───────┘
       │                               │                                │
       │ 1. Generate code_verifier     │                                │
       │    (random 43-128 chars)      │                                │
       │                               │                                │
       │ 2. Create code_challenge      │                                │
       │    SHA256(code_verifier)      │                                │
       │                               │                                │
       │ 3. Authorize with challenge   │                                │
       │https://zoom.us/oauth/authorize│                                │
       │    code_challenge={HASH}      │                                │
       │    code_challenge_method=S256 │                                │
       │──────────────────────────────>│                                │
       │                               │                                │
       │ 4. User authorizes            │                                │
       │──────────────────────────────>│                                │
       │                               │                                │
       │ 5. Return authorization code  │                                │
       │<──────────────────────────────│                                │
       │                               │                                │
       │                               │   Attacker intercepts code     │
       │                               │<───────────────────────────────│
       │                               │                                │
       │                               │   Attacker tries to exchange   │
       │                               │   (but doesn't have verifier!) │
       │                               │<───────────────────────────────│
       │                               │                                │
       │                               │   REJECTED: Missing verifier   │
       │                               │───────────────────────────────>│
       │                               │                                │
       │ 6. Exchange code with verifier│                                │
       │  POST /oauth/token            │                                │
       │    code={CODE}                │                                │
       │    code_verifier={ORIGINAL}   │                                │
       │──────────────────────────────>│                                │
       │                               │                                │
       │                               │ Verify:                        │
       │                               │ SHA256(code_verifier)          │
       │                               │   == code_challenge?           │
       │                               │                                │
       │ 7. Return tokens              │                                │
       │<──────────────────────────────│                                │
       │                               │                                │
```
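
The flow above can be simulated in memory. This is a minimal sketch: `MockAuthServer` and its methods are hypothetical stand-ins (not Zoom's implementation), and it assumes a failed exchange does not invalidate the code, which a real server may handle differently.

```javascript
const crypto = require('crypto');

const s256 = (value) =>
  crypto.createHash('sha256').update(value).digest('base64url');

// Hypothetical stand-in for the authorization server, for illustration only
class MockAuthServer {
  constructor() {
    this.pending = new Map(); // authorization code -> code_challenge
  }

  // Steps 3-5: remember the challenge and hand back a code
  authorize(codeChallenge) {
    const code = crypto.randomBytes(16).toString('hex');
    this.pending.set(code, codeChallenge);
    return code;
  }

  // Steps 6-7: issue a token only if the verifier hashes to the stored challenge
  exchange(code, codeVerifier) {
    const challenge = this.pending.get(code);
    // Assumption: a failed attempt leaves the code usable
    if (!challenge || !codeVerifier || s256(codeVerifier) !== challenge) {
      return { error: 'invalid_grant' };
    }
    this.pending.delete(code); // Codes are single-use
    return { access_token: crypto.randomBytes(16).toString('hex') };
  }
}

const server = new MockAuthServer();
const verifier = crypto.randomBytes(32).toString('base64url'); // Step 1
const code = server.authorize(s256(verifier));                 // Steps 2-5

const attackerResult = server.exchange(code);         // Has the code, no verifier
const appResult = server.exchange(code, verifier);    // Has both
const replayResult = server.exchange(code, verifier); // Code already used

console.log(attackerResult.error);        // invalid_grant
console.log('access_token' in appResult); // true
console.log(replayResult.error);          // invalid_grant
```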

### Key Concept

- **code_verifier:** Random secret the app generates for each authorization request and keeps private until token exchange
- **code_challenge:** Base64url-encoded SHA256 hash of the code_verifier (sent to Zoom)
- **Zoom stores the challenge:** It is tied to the authorization code issued during authorization
- **App proves possession:** It sends the original verifier during token exchange
- **Attacker fails:** Even with an intercepted code, the attacker can't derive the verifier because SHA256 is one-way
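
As a compact summary of these points, RFC 7636 defines the S256 relationship as follows (the server recomputes the right-hand side at token exchange and compares it with the stored challenge):

$$
\text{code\_challenge} = \mathrm{BASE64URL}\big(\mathrm{SHA256}(\mathrm{ASCII}(\text{code\_verifier}))\big)
$$

A SHA256 digest is 256 bits and each base64url character carries 6 bits, so an unpadded S256 challenge always has the same length:

$$
\left\lceil \frac{256}{6} \right\rceil = 43 \text{ characters}
$$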

---

## Implementation

### Step 1: Generate PKCE Parameters

```javascript
const crypto = require('crypto');

function generatePKCE() {
  // Generate random code_verifier: 32 bytes encode to 43 characters (allowed range: 43-128)
  const verifier = crypto
    .randomBytes(32)
    .toString('base64url'); // base64url encoding (no padding)
  
  // Create code_challenge: BASE64URL(SHA256(code_verifier))
  const challenge = crypto
    .createHash('sha256')
    .update(verifier)
    .digest('base64url');
  
  return {
    code_verifier: verifier,
    code_challenge: challenge
  };
}

// Example output:
// {
//   code_verifier: "dBjftJeZ4CVP-mB92K27uhbUJU1p1r_wW1gFWFOEjXk",
//   code_challenge: "E9Melhoa2OwvFrEMTJguCHaoeK1t8URWbuGJSstw-cM"
// }
```
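
Node's `crypto` module is not available in a browser, so an SPA would typically use the Web Crypto API instead. A minimal sketch, assuming a secure context (HTTPS or localhost); the helper names `base64url`, `challengeFor`, and `generateBrowserPKCE` are hypothetical.

```javascript
// Browsers expose Web Crypto globally; the fallback only runs on older Node.js versions
const webCrypto = globalThis.crypto ?? require('crypto').webcrypto;

// Hypothetical helper: encode bytes as base64url without padding
function base64url(bytes) {
  return btoa(String.fromCharCode(...bytes))
    .replace(/\+/g, '-')
    .replace(/\//g, '_')
    .replace(/=+$/, '');
}

// Hypothetical helper: BASE64URL(SHA256(verifier))
async function challengeFor(verifier) {
  const data = new TextEncoder().encode(verifier);
  const digest = await webCrypto.subtle.digest('SHA-256', data);
  return base64url(new Uint8Array(digest));
}

// Hypothetical helper: returns { code_verifier, code_challenge }
async function generateBrowserPKCE() {
  const code_verifier = base64url(webCrypto.getRandomValues(new Uint8Array(32)));
  return { code_verifier, code_challenge: await challengeFor(code_verifier) };
}
```

`subtle.digest` returns a promise, so callers need `await generateBrowserPKCE()` before building the authorization URL.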

### Step 2: Store code_verifier Securely

```javascript
const { code_verifier, code_challenge } = generatePKCE(); // From Step 1

// Store the verifier in the session (server-side) or secure storage (mobile)
req.session.pkce_verifier = code_verifier;

// For mobile apps, use secure storage:
// - iOS: Keychain
// - Android: EncryptedSharedPreferences
```
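
A verifier is only needed between the redirect and the callback, so it helps to make it short-lived and single-use. A minimal in-memory sketch: `VerifierStore`, the session-ID key, and the 10-minute lifetime are illustrative assumptions, and a multi-instance deployment would need shared storage.

```javascript
// Hypothetical single-use store for PKCE verifiers
class VerifierStore {
  // Assumption: a 10-minute lifetime; `now` is injectable so expiry can be tested
  constructor(ttlMs = 10 * 60 * 1000, now = Date.now) {
    this.ttlMs = ttlMs;
    this.now = now;
    this.entries = new Map();
  }

  save(key, verifier) {
    this.entries.set(key, { verifier, expiresAt: this.now() + this.ttlMs });
  }

  // Returns the verifier at most once, or null if it is missing or expired
  take(key) {
    const entry = this.entries.get(key);
    this.entries.delete(key);
    if (!entry || entry.expiresAt <= this.now()) return null;
    return entry.verifier;
  }
}

const store = new VerifierStore();
store.save('session-123', 'example-verifier');
console.log(store.take('session-123')); // example-verifier
console.log(store.take('session-123')); // null
```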

### Step 3: Redirect to Authorization with code_challenge

```javascript
app.get('/auth', (req, res) => {
  const { code_verifier, code_challenge } = generatePKCE();
  
  // Store verifier for later (Step 5)
  req.session.pkce_verifier = code_verifier;
  
  const authURL = new URL('https://zoom.us/oauth/authorize');
  authURL.searchParams.set('response_type', 'code');
  authURL.searchParams.set('client_id', process.env.ZOOM_CLIENT_ID);
  authURL.searchParams.set('redirect_uri', process.env.ZOOM_REDIRECT_URL);
  authURL.searchParams.set('code_challenge', code_challenge);
  authURL.searchParams.set('code_challenge_method', 'S256'); // SHA256
  
  res.redirect(authURL.toString());
});
```
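
Building the URL in a standalone function makes it easy to unit test and to add a `state` value alongside PKCE (see [state-parameter.md](state-parameter.md)). A sketch: `buildAuthURL`, its argument names, and the example client ID and redirect URI are hypothetical.

```javascript
const crypto = require('crypto');

// Hypothetical helper: builds the authorization URL from plain values
function buildAuthURL({ clientId, redirectUri, codeChallenge, state }) {
  const url = new URL('https://zoom.us/oauth/authorize');
  // URLSearchParams percent-encodes each value, including the redirect URI
  url.search = new URLSearchParams({
    response_type: 'code',
    client_id: clientId,
    redirect_uri: redirectUri,
    code_challenge: codeChallenge,
    code_challenge_method: 'S256',
    state
  }).toString();
  return url;
}

const authURL = buildAuthURL({
  clientId: 'example-client-id',               // Placeholder
  redirectUri: 'https://example.com/callback', // Placeholder
  codeChallenge: 'E9Melhoa2OwvFrEMTJguCHaoeK1t8URWbuGJSstw-cM',
  state: crypto.randomBytes(16).toString('hex')
});

console.log(authURL.searchParams.get('code_challenge_method')); // S256
```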

### Step 4: Exchange Code with code_verifier

```javascript
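const axios = require('axios');
const qs = require('qs');

// Assumes an Express `app` with session middleware; saveTokens() is your own storage helper
app.get('/callback', async (req, res) => {
  const { code } = req.query;
  const code_verifier = req.session.pkce_verifier; // Retrieve stored verifier
  
  // The code is absent if the user denied access; the verifier is absent if the session expired
  if (!code || !code_verifier) {
    return res.status(400).send('Missing authorization code or PKCE verifier');
  }
  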
  try {
    const response = await axios.post(
      'https://zoom.us/oauth/token',
      qs.stringify({
        grant_type: 'authorization_code',
        code: code,
        redirect_uri: process.env.ZOOM_REDIRECT_URL,
        code_verifier: code_verifier // Prove possession of original verifier
      }),
      {
        headers: {
          // Server-side only: never ship ZOOM_CLIENT_SECRET in a mobile app or SPA
          'Authorization': `Basic ${Buffer.from(
            `${process.env.ZOOM_CLIENT_ID}:${process.env.ZOOM_CLIENT_SECRET}`
          ).toString('base64')}`,
          'Content-Type': 'application/x-www-form-urlencoded'
        }
      }
    );
    
    const { access_token, refresh_token } = response.data;
    
    // Success! Store tokens
    await saveTokens({ access_token, refresh_token });
    
    // Clean up verifier
    delete req.session.pkce_verifier;
    
    res.send('Authorization successful!');
  } catch (error) {
    res.status(500).send('Token exchange failed');
  }
});
```

---

## PKCE Methods

Zoom supports two `code_challenge_method` values:

| Method | Description | Security | Support |
|--------|-------------|----------|---------|
| **S256** | SHA256 hash of verifier | ✅ **Recommended** | All OAuth 2.0 servers |
| **plain** | Verifier sent as-is (no hash) | ⚠️ Weaker | Legacy support only |

**Always use S256:**

```javascript
// ✅ RECOMMENDED
authURL.searchParams.set('code_challenge_method', 'S256');
```

```javascript
// ❌ AVOID (less secure)
authURL.searchParams.set('code_challenge_method', 'plain');
```
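
The difference matters when an attacker can also observe the authorization request. A minimal sketch of the server-side comparison from RFC 7636 (the `matches` helper is hypothetical, not Zoom's code) shows what happens if the attacker replays the observed challenge as the verifier:

```javascript
const crypto = require('crypto');

// Hypothetical server-side check for both challenge methods
function matches(method, challenge, verifier) {
  const expected = method === 'S256'
    ? crypto.createHash('sha256').update(verifier).digest('base64url')
    : verifier; // 'plain': the challenge is the verifier itself
  return expected === challenge;
}

const verifier = 'dBjftJeZ4CVP-mB92K27uhbUJU1p1r_wW1gFWFOEjXk';
const plainChallenge = verifier;
const s256Challenge = 'E9Melhoa2OwvFrEMTJguCHaoeK1t8URWbuGJSstw-cM';

// Attacker submits the challenge seen in the URL as if it were the verifier
console.log(matches('plain', plainChallenge, plainChallenge)); // true (attack works)
console.log(matches('S256', s256Challenge, s256Challenge));    // false (attack fails)

// The legitimate app still passes with the real verifier
console.log(matches('S256', s256Challenge, verifier));         // true
```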

---

## Security Benefits

### Without PKCE (Vulnerable)

```
Attacker intercepts authorization code
   ↓
Attacker exchanges code with client_secret
   ↓
Attacker gets access_token and refresh_token
   ↓
Attacker has full account access
```

### With PKCE (Protected)

```
Attacker intercepts authorization code
   ↓
Attacker tries to exchange code
   ↓
Zoom: "Provide code_verifier"
   ↓
Attacker doesn't have original verifier
   ↓
Token exchange FAILS
   ↓
Legitimate app exchanges with correct verifier
   ↓
Legitimate app gets tokens
```

---

## Common Mistakes

### 1. Not Storing code_verifier

```javascript
// ❌ WRONG: Generating new verifier on callback
app.get('/callback', async (req, res) => {
  const { code_challenge } = generatePKCE(); // New verifier!
  // This won't match the original challenge
});
```

```javascript
// ✅ CORRECT: Retrieve stored verifier
app.get('/callback', async (req, res) => {
  const code_verifier = req.session.pkce_verifier; // Original verifier
});
```

### 2. Using 'plain' Method

```javascript
// ❌ AVOID
code_challenge_method: 'plain' // Challenge equals the verifier, so it is exposed in the URL
```

```javascript
// ✅ RECOMMENDED
code_challenge_method: 'S256' // SHA256 hashing
```

### 3. Exposing code_verifier

```javascript
// ❌ WRONG: Including verifier in URL
authURL.searchParams.set('code_verifier', verifier); // Don't send verifier during auth!
```

```javascript
// ✅ CORRECT: Only send code_challenge
authURL.searchParams.set('code_challenge', challenge);
authURL.searchParams.set('code_challenge_method', 'S256');
```
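
A small guard before redirecting can catch this mistake early. A minimal sketch; `assertNoVerifierLeak` is a hypothetical helper, not part of any Zoom SDK.

```javascript
// Hypothetical guard: throws if the verifier appears in the authorization URL
function assertNoVerifierLeak(authURL, verifier) {
  const params = new URL(authURL).searchParams;
  // Checking values as well as names also catches a 'plain' challenge
  const leaked = params.has('code_verifier') || [...params.values()].includes(verifier);
  if (leaked) {
    throw new Error('code_verifier must not appear in the authorization URL');
  }
}

// Passes silently: only the hashed challenge is in the URL
assertNoVerifierLeak(
  'https://zoom.us/oauth/authorize?code_challenge=E9Melhoa2OwvFrEMTJguCHaoeK1t8URWbuGJSstw-cM',
  'dBjftJeZ4CVP-mB92K27uhbUJU1p1r_wW1gFWFOEjXk'
);
```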

---

## Mobile App Implementation

### iOS (Swift)

```swift
import CryptoKit

func generatePKCE() -> (verifier: String, challenge: String) {
    // Generate random verifier
    var buffer = [UInt8](repeating: 0, count: 32)
    _ = SecRandomCopyBytes(kSecRandomDefault, buffer.count, &buffer)
    let verifier = Data(buffer).base64EncodedString()
        .replacingOccurrences(of: "+", with: "-")
        .replacingOccurrences(of: "/", with: "_")
        .replacingOccurrences(of: "=", with: "")
    
    // Create SHA256 challenge
    let data = verifier.data(using: .utf8)!
    let hash = SHA256.hash(data: data)
    let challenge = Data(hash).base64EncodedString()
        .replacingOccurrences(of: "+", with: "-")
        .replacingOccurrences(of: "/", with: "_")
        .replacingOccurrences(of: "=", with: "")
    
    return (verifier, challenge)
}

// Store verifier in Keychain
KeychainWrapper.standard.set(verifier, forKey: "pkce_verifier")
```

### Android (Kotlin)

```kotlin
import java.security.MessageDigest
import java.security.SecureRandom
import android.util.Base64
import androidx.security.crypto.EncryptedSharedPreferences

fun generatePKCE(): Pair<String, String> {
    // Generate random verifier
    val bytes = ByteArray(32)
    SecureRandom().nextBytes(bytes)
    val verifier = Base64.encodeToString(bytes, 
        Base64.URL_SAFE or Base64.NO_WRAP or Base64.NO_PADDING)
    
    // Create SHA256 challenge
    val digest = MessageDigest.getInstance("SHA-256")
    val hash = digest.digest(verifier.toByteArray())
    val challenge = Base64.encodeToString(hash,
        Base64.URL_SAFE or Base64.NO_WRAP or Base64.NO_PADDING)
    
    return Pair(verifier, challenge)
}

// Inside your sign-in function: store verifier in EncryptedSharedPreferences
val (verifier, challenge) = generatePKCE()
val encryptedPrefs = EncryptedSharedPreferences.create(...)
encryptedPrefs.edit().putString("pkce_verifier", verifier).apply()
```
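
Both mobile versions convert standard base64 to base64url: Swift with three string replacements, Kotlin with the `URL_SAFE` and `NO_PADDING` flags. A small sketch of why that step matters, using a hypothetical `toBase64Url` helper and bytes chosen to trigger every substitution:

```javascript
// Hypothetical helper mirroring the Swift replacements
function toBase64Url(base64) {
  return base64.replace(/\+/g, '-').replace(/\//g, '_').replace(/=/g, '');
}

const bytes = Buffer.from([0xfb, 0xff]);

console.log(bytes.toString('base64'));              // +/8=
console.log(toBase64Url(bytes.toString('base64'))); // -_8
console.log(bytes.toString('base64url'));           // -_8
```

Skipping the conversion leaves `+`, `/`, or `=` in the challenge, which will not match the base64url value the server computes.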

---

## Testing PKCE Implementation

### 1. Verify code_challenge Format

```javascript
const { code_verifier, code_challenge } = generatePKCE();

console.log('Verifier length:', code_verifier.length); // Should be 43-128
console.log('Challenge length:', code_challenge.length); // Should be 43 for S256
console.log('Verifier chars:', /^[A-Za-z0-9_-]+$/.test(code_verifier)); // true
console.log('Challenge chars:', /^[A-Za-z0-9_-]+$/.test(code_challenge)); // true
```

### 2. Verify SHA256 Hashing

```javascript
const crypto = require('crypto');

const verifier = "dBjftJeZ4CVP-mB92K27uhbUJU1p1r_wW1gFWFOEjXk";
const expected_challenge = "E9Melhoa2OwvFrEMTJguCHaoeK1t8URWbuGJSstw-cM";

const computed_challenge = crypto
  .createHash('sha256')
  .update(verifier)
  .digest('base64url');

console.log(computed_challenge === expected_challenge); // Should be true
```

### 3. Test Token Exchange

```bash
curl -X POST https://zoom.us/oauth/token \
  -H "Authorization: Basic $(echo -n 'CLIENT_ID:CLIENT_SECRET' | base64)" \
  -H "Content-Type: application/x-www-form-urlencoded" \
  -d "grant_type=authorization_code" \
  -d "code=YOUR_AUTH_CODE" \
  -d "redirect_uri=YOUR_REDIRECT_URI" \
  -d "code_verifier=YOUR_CODE_VERIFIER"

# Should return { access_token, refresh_token, ... }
```

---

## PKCE Specification

PKCE follows **RFC 7636**:
- https://datatracker.ietf.org/doc/html/rfc7636

---

## Next Steps

- **Implement PKCE in your app** → [../examples/pkce-implementation.md](../examples/pkce-implementation.md)
- **Add state parameter** → [state-parameter.md](state-parameter.md)
- **Understand OAuth flows** → [oauth-flows.md](oauth-flows.md)
