# Scopes Architecture

Zoom OAuth uses scopes to limit which APIs a token can call. Zoom supports two scope formats, Classic and Granular, and the one you choose determines how narrowly you can restrict that access.

## Scope Types

| Type | Format | Example | Status |
|------|--------|---------|--------|
| **Classic** | `resource:level` | `meeting:write:admin` | Active |
| **Granular** | `service:action:data_claim:access` | `meeting:write:meeting:admin` | Active (newer) |

## Classic Scopes

### Format

```
{resource}:{action}:{level}
```

**Examples:**
- `meeting:read` - Read user's own meetings
- `meeting:write:admin` - Create/update meetings for all account users
- `recording:read:master` - Read recordings across all sub-accounts
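
A minimal sketch of splitting a Classic scope into its parts. `parseClassicScope` is a hypothetical helper, and it assumes `admin` and `master` are the only level suffixes.

```javascript
// Assumption: "admin" and "master" are the only level suffixes.
const CLASSIC_LEVELS = new Set(['admin', 'master']);

// Hypothetical helper: splits a Classic scope into resource, action, and level.
function parseClassicScope(scope) {
  const parts = scope.split(':');
  // Remove the trailing level if present; null means "own data only".
  const level = CLASSIC_LEVELS.has(parts[parts.length - 1]) ? parts.pop() : null;
  // Some scopes, such as user:master, have no action segment.
  const [resource, action = null] = parts;
  return { resource, action, level };
}

console.log(parseClassicScope('meeting:write:admin'));
// { resource: 'meeting', action: 'write', level: 'admin' }
console.log(parseClassicScope('meeting:read'));
// { resource: 'meeting', action: 'read', level: null }
console.log(parseClassicScope('user:master'));
// { resource: 'user', action: null, level: 'master' }
```

Reading the level from the end of the string handles both two-segment and three-segment scopes with the same code.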

### Scope Levels

| Level | Access | Who Can Authorize | Example |
|-------|--------|-------------------|---------|
| **(none)** | Own data only | Any user | `meeting:read` |
| `:admin` | Account-wide | Admin role required | `meeting:write:admin` |
| `:master` | Multi-account | Account owner only | `user:master` |
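
The table can be sketched as a pre-flight check that warns a user before they hit a consent screen they cannot approve. The role names (`member`, `admin`, `owner`) and `canAuthorize` are hypothetical, and the sketch assumes an account owner can also authorize `:admin` scopes. Zoom enforces the actual rule.

```javascript
// Hypothetical role names, ranked by privilege.
// Assumption: a higher role can authorize everything a lower role can.
const ROLE_RANK = new Map([['member', 0], ['admin', 1], ['owner', 2]]);

// Minimum rank needed for each level suffix; no suffix means any user.
const LEVEL_RANK = new Map([['admin', 1], ['master', 2]]);

// Hypothetical helper: unknown roles are rejected.
function canAuthorize(role, scope) {
  const suffix = scope.split(':').pop();
  const required = LEVEL_RANK.get(suffix) ?? 0;
  return (ROLE_RANK.get(role) ?? -1) >= required;
}

console.log(canAuthorize('member', 'meeting:read'));        // true
console.log(canAuthorize('member', 'meeting:write:admin')); // false
console.log(canAuthorize('admin', 'user:master'));          // false
console.log(canAuthorize('owner', 'user:master'));          // true
```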

### Common Classic Scopes

```
meeting:read               # View own meetings
meeting:write              # Create/edit own meetings
meeting:write:admin        # Manage all account meetings

user:read                  # View own profile
user:write:admin           # Manage account users

recording:read             # View own recordings
recording:write:admin      # Manage account recordings

webinar:read               # View own webinars
webinar:write:admin        # Manage account webinars

imchat:bot                 # Team Chat bot access
```

## Granular Scopes

### Format

```
{service}:{action}:{data_claim}:{access_level}
```

**Examples:**
- `meeting:read:meeting:user` - Read user's own meetings
- `meeting:write:invite_links:admin` - Create invite links for account
- `recording:delete:recording_file:admin` - Delete recording files account-wide

### Components

1. **service**: API category (meeting, user, recording, etc.)
2. **action**: Operation (read, write, delete, etc.)
3. **data_claim**: Specific data type (meeting, participant, invite_links, etc.)
4. **access_level**: Scope of access (user, admin, account, etc.)
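
The four components map directly onto the colon-separated segments. A minimal sketch for the four-segment format shown on this page; `parseGranularScope` is a hypothetical helper. Some Granular scopes, such as `meeting:read:registrant`, have no access level segment, and this helper rejects them.

```javascript
// Hypothetical helper. Parses only the four-segment Granular format.
function parseGranularScope(scope) {
  const parts = scope.split(':');
  // Reject Classic scopes, Granular scopes without an access level, and strings with empty segments.
  if (parts.length !== 4 || parts.some((part) => part === '')) {
    throw new Error(`Not a four-segment Granular scope: ${scope}`);
  }
  const [service, action, dataClaim, accessLevel] = parts;
  return { service, action, dataClaim, accessLevel };
}

const parsed = parseGranularScope('meeting:write:invite_links:admin');
console.log(parsed.dataClaim);   // invite_links
console.log(parsed.accessLevel); // admin
```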

### Access Levels (Granular)

| Level | Access | Example |
|-------|--------|---------|
| `user` | Own data | `meeting:read:meeting:user` |
| `admin` | Account-wide | `meeting:write:meeting:admin` |
| `account` | Account settings | `account:read:settings:account` |

## Classic vs Granular Comparison

### Meetings Scope Example

| Classic | Granular Equivalent |
|---------|---------------------|
| `meeting:read` | `meeting:read:meeting:user` + `meeting:read:list_meetings:user` |
| `meeting:write:admin` | `meeting:write:meeting:admin` + `meeting:write:settings:admin` + more |
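
One way to use this mapping is to plan a migration from Classic to Granular scopes. The sketch below encodes only the two rows above; `planMigration` and the `complete` flag are hypothetical, and the `meeting:write:admin` row is marked incomplete because the table lists it with "+ more".

```javascript
// Only the two rows from the table; this is not a full mapping.
// Assumption: the meeting:read row lists every equivalent scope.
const CLASSIC_TO_GRANULAR = new Map([
  ['meeting:read', {
    scopes: ['meeting:read:meeting:user', 'meeting:read:list_meetings:user'],
    complete: true,
  }],
  ['meeting:write:admin', {
    scopes: ['meeting:write:meeting:admin', 'meeting:write:settings:admin'],
    complete: false, // the table says "+ more"
  }],
]);

// Hypothetical helper: collects known equivalents and flags gaps for review.
function planMigration(classicScopes) {
  const granular = new Set();
  const needsReview = [];
  for (const scope of classicScopes) {
    const entry = CLASSIC_TO_GRANULAR.get(scope);
    entry?.scopes.forEach((s) => granular.add(s));
    // Unknown or partially mapped scopes need a manual check.
    if (!entry?.complete) needsReview.push(scope);
  }
  return { granular: [...granular], needsReview };
}

const plan = planMigration(['meeting:read', 'meeting:write:admin', 'user:read']);
console.log(plan.granular.length); // 4
console.log(plan.needsReview);     // [ 'meeting:write:admin', 'user:read' ]
```

Flagging partial rows avoids silently dropping permissions the Classic scope used to grant.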

### Why Granular Scopes Exist

**Classic scopes** are broad:
- `meeting:write:admin` grants ALL meeting write permissions account-wide
- Includes create, update, delete, settings, etc.

**Granular scopes** are specific:
- `meeting:write:meeting:admin` - Only create/update meetings
- `meeting:delete:meeting:admin` - Only delete meetings
- `meeting:write:settings:admin` - Only update settings

**Principle of Least Privilege:** Request only the granular scopes you need.
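
One way to apply this is to derive the scope list from the operations the app performs instead of writing it by hand. The operation names and `scopesFor` are hypothetical; the scope strings come from the list above.

```javascript
// Hypothetical operation names mapped to the Granular scopes listed above.
const OPERATION_SCOPES = new Map([
  ['createMeeting', 'meeting:write:meeting:admin'],
  ['updateMeeting', 'meeting:write:meeting:admin'],
  ['deleteMeeting', 'meeting:delete:meeting:admin'],
  ['updateSettings', 'meeting:write:settings:admin'],
]);

// Hypothetical helper: returns a deduplicated, space-separated scope string.
function scopesFor(operations) {
  const scopes = new Set();
  for (const op of operations) {
    const scope = OPERATION_SCOPES.get(op);
    if (!scope) throw new Error(`No scope mapped for operation: ${op}`);
    scopes.add(scope);
  }
  return [...scopes].join(' ');
}

// An app that never deletes meetings never asks for the delete scope.
console.log(scopesFor(['createMeeting', 'updateMeeting']));
// meeting:write:meeting:admin
```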

## Choosing Between Classic and Granular

### Use Classic When:
- You need broad access (e.g., full meeting management)
- You prefer a shorter scope list that is simpler to manage
- You are migrating a legacy app

### Use Granular When:
- You need specific permissions only
- You are applying the principle of least privilege
- You are building a security-sensitive app

### Can You Mix?

✅ **Yes**, you can request both Classic and Granular scopes in the same app.

```
scope=meeting:read user:write:admin meeting:write:invite_links:admin
```
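
The string above is shown unencoded. In a real URL the spaces and colons are escaped, which `URLSearchParams` handles. A short sketch using the same three scopes:

```javascript
// Two Classic scopes and one Granular scope, as in the example above.
const mixedScopes = [
  'meeting:read',
  'user:write:admin',
  'meeting:write:invite_links:admin',
];

// URLSearchParams encodes ":" as %3A and spaces as "+".
const query = new URLSearchParams({ scope: mixedScopes.join(' ') }).toString();
console.log(query);
// scope=meeting%3Aread+user%3Awrite%3Aadmin+meeting%3Awrite%3Ainvite_links%3Aadmin

// Parsing the query string recovers the original space-separated value.
const decoded = new URLSearchParams(query).get('scope');
console.log(decoded.split(' ').length); // 3
```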

## Requesting Scopes

### During App Creation (S2S OAuth, Chatbot)

Scopes are configured in Zoom Marketplace:
1. Open your app at https://marketplace.zoom.us
2. Click the "Scopes" tab
3. Select the required scopes (Classic or Granular)
4. Click "Continue"

Each access token issued to the app includes all configured scopes.
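
A minimal sketch of confirming which scopes an S2S app received, assuming Node.js 18+ (global `fetch`). The `account_credentials` grant, the `account_id` parameter, and Basic authentication are assumptions not covered on this page, so check them against Zoom's S2S OAuth docs. Both function names are hypothetical.

```javascript
// Hypothetical helper. Assumption: S2S tokens use the account_credentials
// grant with an account_id parameter and HTTP Basic client authentication.
function buildS2STokenRequest({ accountId, clientId, clientSecret }) {
  const basic = Buffer.from(`${clientId}:${clientSecret}`).toString('base64');
  return {
    url: 'https://zoom.us/oauth/token',
    init: {
      method: 'POST',
      headers: {
        Authorization: `Basic ${basic}`,
        'Content-Type': 'application/x-www-form-urlencoded',
      },
      // No scope parameter: scopes come from the Marketplace configuration.
      body: new URLSearchParams({
        grant_type: 'account_credentials',
        account_id: accountId,
      }).toString(),
    },
  };
}

// Hypothetical helper: requests a token and returns its scopes as an array.
async function fetchConfiguredScopes(credentials) {
  const { url, init } = buildS2STokenRequest(credentials);
  const res = await fetch(url, init);
  if (!res.ok) throw new Error(`Token request failed: HTTP ${res.status}`);
  const { scope } = await res.json();
  return scope.split(' ');
}
```

Building the request separately from sending it keeps the credential handling testable without network access.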

### During Authorization (User OAuth, Device Flow)

Scopes are requested at authorization time. For User OAuth, pass them in the `scope` parameter of the authorization URL:

```javascript
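// Hypothetical environment variable names; use your app's own values
const CLIENT_ID = process.env.ZOOM_CLIENT_ID;
const REDIRECT_URI = process.env.ZOOM_REDIRECT_URI;

const authURL = new URL('https://zoom.us/oauth/authorize');
authURL.searchParams.set('response_type', 'code');
authURL.searchParams.set('client_id', CLIENT_ID);
authURL.searchParams.set('redirect_uri', REDIRECT_URI);

// Request specific scopes (space-separated)
authURL.searchParams.set('scope', 'meeting:read user:read recording:read');

// Send the user to this URL; the consent screen lists these scopes
console.log(authURL.toString());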
```

## Scope Consent Screen

When a user authorizes your app, they see a consent screen similar to this:

```
[Your App Name] wants to:

✓ View your meetings (meeting:read)
✓ View your profile (user:read)
✓ View your recordings (recording:read)

[Deny] [Authorize]
```

## Scope Errors

### Error 4711: Scope Mismatch

**Cause:** The token's scopes don't include the scope that the API endpoint requires.

**Example:**
```javascript
// Token has: meeting:read
// API requires: meeting:write
await axios.post('https://api.zoom.us/v2/users/me/meetings', {...}, {
  headers: { Authorization: `Bearer ${token}` }
});
// Error 4711: Insufficient scope
```

**Solution:**
1. Add required scope in Zoom Marketplace (S2S/Chatbot)
2. OR request scope in authorization URL (User/Device)
3. Re-authorize user to grant new scopes
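
The fix depends on the flow, so an error handler can branch on it. A minimal sketch, assuming an axios-style error whose response body has a numeric `code` field; that shape, the flow names, the returned labels, and `scopeRemediation` are all hypothetical.

```javascript
const SCOPE_MISMATCH = 4711;

// Hypothetical flow names for apps whose scopes live in Zoom Marketplace.
const MARKETPLACE_FLOWS = new Set(['s2s', 'chatbot']);

// Hypothetical helper. Assumption: the error body carries a numeric `code`.
// Returns null for errors unrelated to scopes so the caller can rethrow them.
function scopeRemediation(err, flow) {
  if (err.response?.data?.code !== SCOPE_MISMATCH) return null;
  return MARKETPLACE_FLOWS.has(flow) ? 'add-scope-in-marketplace' : 'reauthorize-user';
}

// Simulated error object, standing in for a rejected axios call.
const simulated = { response: { data: { code: 4711 } } };
console.log(scopeRemediation(simulated, 's2s'));          // add-scope-in-marketplace
console.log(scopeRemediation(simulated, 'user'));         // reauthorize-user
console.log(scopeRemediation(new Error('boom'), 'user')); // null
```

Retrying with the same token will not resolve a scope mismatch, so this error is better routed to a fix than to a retry loop.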

## Checking Token Scopes

### Read Scopes from the Token Response

```javascript
// S2S OAuth: scopes returned in token response
const { access_token, scope } = tokenResponse.data;
console.log('Scopes:', scope); // "meeting:read user:read recording:write"

// User OAuth: scopes returned during token exchange
const { access_token, scope } = tokenResponse.data;
console.log('Granted scopes:', scope.split(' ')); // ['meeting:read', 'user:read', ...]
```
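
Once you have the `scope` string, you can compare it against what the app needs before making any API call. A minimal sketch; `missingScopes` is a hypothetical helper that does exact string matching only and does not treat a broader scope as covering a narrower one.

```javascript
// Hypothetical helper: returns required scopes absent from the granted string.
// Exact matching only; no Classic-to-Granular or level inference.
function missingScopes(grantedScope, required) {
  const granted = new Set(grantedScope.split(' ').filter(Boolean));
  return required.filter((scope) => !granted.has(scope));
}

const grantedScope = 'meeting:read user:read recording:write';
console.log(missingScopes(grantedScope, ['meeting:read', 'meeting:write']));
// [ 'meeting:write' ]
```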

### API to Get Token Scopes

```bash
curl -H "Authorization: Bearer {access_token}" \
  https://zoom.us/oauth/token
```

## Best Practices

### 1. Request Minimum Scopes Needed

```javascript
// ❌ AVOID: Requesting broad admin access when not needed
scope: "meeting:write:admin user:write:admin recording:write:admin"

// ✅ PREFER: Request only what you need
scope: "meeting:read user:read"
```

### 2. Use Granular Scopes for Specific Operations

```javascript
// ❌ Classic (broad)
scope: "meeting:write:admin" // Includes create, update, delete, settings, etc.

// ✅ Granular (specific)
scope: "meeting:write:meeting:admin" // Only create/update meetings
```

### 3. Document Required Scopes

```javascript
/**
 * Create a meeting for a user
 * Required scope: meeting:write:admin (Classic) or meeting:write:meeting:admin (Granular)
 */
async function createMeeting(userId, meetingData) {
  // ...
}
```
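
A documented requirement can also be enforced at runtime. The sketch below accepts either the Classic or the Granular scope from the comment above; `requireAnyScope`, the `session` object, and the stub body are hypothetical.

```javascript
// Hypothetical wrapper: runs fn only if the session holds at least one accepted scope.
// Assumption: session.scope is the space-separated string from the token response.
function requireAnyScope(accepted, fn) {
  return (session, ...args) => {
    const granted = new Set(session.scope.split(' '));
    if (!accepted.some((scope) => granted.has(scope))) {
      throw new Error(`Requires one of: ${accepted.join(', ')}`);
    }
    return fn(session, ...args);
  };
}

// Stub standing in for the real API call.
const guardedCreateMeeting = requireAnyScope(
  ['meeting:write:admin', 'meeting:write:meeting:admin'],
  (session, userId) => `would create a meeting for ${userId}`,
);

console.log(guardedCreateMeeting({ scope: 'meeting:write:meeting:admin' }, 'u1'));
// would create a meeting for u1
```

Failing locally names the missing scope directly, which is easier to debug than an Error 4711 from the API.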

## Reference Documentation

- **Classic Scopes** → [../references/classic-scopes.md](../references/classic-scopes.md)
- **Granular Scopes** → [../references/granular-scopes.md](../references/granular-scopes.md)
- **Scope Errors** → [../troubleshooting/scope-issues.md](../troubleshooting/scope-issues.md)
