# State Parameter (CSRF Protection)

The `state` parameter prevents Cross-Site Request Forgery (CSRF) attacks in OAuth flows by binding each callback to the user session that started the authorization request.

## What is CSRF in OAuth?

### Attack Scenario (Without State)

```
1. Attacker initiates OAuth flow for victim's account
2. Attacker gets authorization code in callback
3. Attacker tricks victim into visiting callback URL with attacker's code
4. Victim's app exchanges code and links attacker's Zoom account to victim's app account
5. Attacker now has access to victim's app data
```

### Protection (With State)

```
1. App generates a random state before redirecting to Zoom's authorization page
2. App stores state in the user's session
3. Zoom echoes the same state back in the callback
4. App verifies the returned state matches the one in the session
5. If state is missing or doesn't match → Reject (possible CSRF)
```
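The protection steps above can be sketched without a web framework. This is a minimal simulation, assuming plain objects stand in for server-side sessions; `startAuth` and `acceptCallback` are hypothetical names.

```javascript
const crypto = require('crypto');

// Hypothetical helper: generate a state and store it in the session (steps 1-2)
function startAuth(session) {
  session.oauthState = crypto.randomBytes(16).toString('hex');
  return session.oauthState; // Sent to Zoom and echoed back in the callback (step 3)
}

// Hypothetical helper: accept only the state this session issued (steps 4-5)
function acceptCallback(session, receivedState) {
  const expected = session.oauthState;
  delete session.oauthState;
  return Boolean(expected) && receivedState === expected;
}

const attackerSession = {};
const victimSession = {};

// Forged callback: the attacker's state arrives in the victim's session
const attackerState = startAuth(attackerSession);
startAuth(victimSession);
const forged = acceptCallback(victimSession, attackerState); // false

// Legitimate callback: the victim's own state comes back
const victimState = startAuth(victimSession);
const legitimate = acceptCallback(victimSession, victimState); // true
```

The attacker holds a valid state, but it belongs to a different session, so the forged callback is rejected.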

## Implementation

### Step 1: Generate Random State

```javascript
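const crypto = require('crypto');
const express = require('express');
const session = require('express-session'); // Assumption: any server-side session middleware works

const app = express();
app.use(session({
  secret: process.env.SESSION_SECRET, // Hypothetical env var name
  resave: false,
  saveUninitialized: false,
  // 'lax' lets the browser send the session cookie on the top-level redirect back from Zoom
  cookie: { httpOnly: true, sameSite: 'lax', secure: process.env.NODE_ENV === 'production' },
}));
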
app.get('/auth', (req, res) => {
  // Generate cryptographically secure random state
  const state = crypto.randomBytes(16).toString('hex');
  
  // Store in session (server-side)
  req.session.oauthState = state;
  
  const authURL = new URL('https://zoom.us/oauth/authorize');
  authURL.searchParams.set('response_type', 'code');
  authURL.searchParams.set('client_id', process.env.ZOOM_CLIENT_ID);
  authURL.searchParams.set('redirect_uri', process.env.ZOOM_REDIRECT_URL);
  authURL.searchParams.set('state', state); // Include state
  
  res.redirect(authURL.toString());
});
```

### Step 2: Verify State in Callback

```javascript
app.get('/callback', async (req, res) => {
  const { code, state } = req.query;
  const sessionState = req.session.oauthState;
  
  // Verify state matches
  if (state !== sessionState) {
    return res.status(403).send('Invalid state parameter - possible CSRF attack');
  }
  
  // Clean up state (one-time use)
  delete req.session.oauthState;
  
  // Proceed with token exchange
  const tokens = await exchangeCodeForToken(code);
  // ...
});
```
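The verification can also be factored into a reusable function. One possible version follows, using a constant-time comparison as optional hardening; `consumeState` is a hypothetical name and `session` is assumed to be any object holding `oauthState`.

```javascript
const crypto = require('crypto');

// Hypothetical helper: true only if `received` equals the state stored in the session
function consumeState(session, received) {
  const expected = session.oauthState;
  delete session.oauthState; // One-time use, whatever the outcome

  // Reject a missing stored state and non-string input
  // (a repeated query key such as ?state=a&state=b is parsed as an array)
  if (!expected || typeof received !== 'string') {
    return false;
  }

  const expectedBytes = Buffer.from(expected);
  const receivedBytes = Buffer.from(received);

  // timingSafeEqual throws on buffers of different lengths, so compare lengths first
  return expectedBytes.length === receivedBytes.length
    && crypto.timingSafeEqual(expectedBytes, receivedBytes);
}
```

In a route handler, call `consumeState(req.session, req.query.state)` and return a 403 when it is `false`.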

## State Parameter Flow

```
┌─────────────┐               ┌──────────────┐               ┌──────────────┐
│  Your App   │               │ User Session │               │  Zoom OAuth  │
└──────┬──────┘               └──────┬───────┘               └──────┬───────┘
       │                             │                              │
       │ 1. Generate state           │                              │
       │    state = "abc123"         │                              │
       │                             │                              │
       │ 2. Store in session         │                              │
       │────────────────────────────>│ session.oauthState = "abc123"│
       │                             │                              │
       │ 3. Redirect to authorize with state                        │
       │https://zoom.us/oauth/authorize?state=abc123                │
       │───────────────────────────────────────────────────────────>│
       │                             │                              │
       │ 4. User authorizes          │                              │
       │                             │                              │
       │ 5. Redirect to callback with state                         │
       │  /callback?code=xyz&state=abc123                           │
       │<───────────────────────────────────────────────────────────│
       │                             │                              │
       │ 6. Retrieve session state   │                              │
       │<────────────────────────────│ sessionState = "abc123"      │
       │                             │                              │
       │ 7. Verify state === sessionState                           │
       │    "abc123" === "abc123" ✓  │                              │
       │                             │                              │
       │ 8. Exchange code for token  │                              │
       │───────────────────────────────────────────────────────────>│
       │                             │                              │
```
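Step 8 should run only after step 7 succeeds. A minimal sketch of what `exchangeCodeForToken` might look like, assuming the token endpoint is `https://zoom.us/oauth/token`, the client authenticates with HTTP Basic, and Node 18+ provides `fetch`; `buildTokenRequest` and `ZOOM_CLIENT_SECRET` are hypothetical names.

```javascript
// Hypothetical helper: build a standard authorization_code token request
function buildTokenRequest({ code, clientId, clientSecret, redirectUri }) {
  const credentials = Buffer.from(`${clientId}:${clientSecret}`).toString('base64');
  return {
    url: 'https://zoom.us/oauth/token', // Assumption: token endpoint
    options: {
      method: 'POST',
      headers: {
        Authorization: `Basic ${credentials}`,
        'Content-Type': 'application/x-www-form-urlencoded',
      },
      body: new URLSearchParams({
        grant_type: 'authorization_code',
        code,
        redirect_uri: redirectUri, // Must match the value sent to /oauth/authorize
      }).toString(),
    },
  };
}

async function exchangeCodeForToken(code) {
  const { url, options } = buildTokenRequest({
    code,
    clientId: process.env.ZOOM_CLIENT_ID,
    clientSecret: process.env.ZOOM_CLIENT_SECRET, // Hypothetical env var name
    redirectUri: process.env.ZOOM_REDIRECT_URL,
  });

  const response = await fetch(url, options);
  if (!response.ok) {
    throw new Error(`Token exchange failed: HTTP ${response.status}`);
  }
  return response.json();
}
```

`state` is not part of this request: it is checked by your app only, so the token endpoint cannot detect a forged callback for you.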

## Common Mistakes

### 1. Not Verifying State

```javascript
// ❌ WRONG: Accepting any state
app.get('/callback', async (req, res) => {
  const { code } = req.query;
  // No state verification!
  await exchangeCodeForToken(code);
});
```

```javascript
// ✅ CORRECT: Verifying state
app.get('/callback', async (req, res) => {
  const { code, state } = req.query;
  
  if (state !== req.session.oauthState) {
    return res.status(403).send('CSRF detected');
  }
  
  await exchangeCodeForToken(code);
});
```
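A bare equality check leaves a gap: if the victim never started a flow and the attacker omits `state`, both sides are `undefined`. The sketch below illustrates this with plain objects standing in for `req.session` and `req.query`; `naiveCheck` and `strictCheck` are hypothetical names.

```javascript
// Hypothetical helper: equality only
const naiveCheck = (session, query) => query.state === session.oauthState;

// Hypothetical helper: also requires that a state was actually stored
const strictCheck = (session, query) =>
  Boolean(session.oauthState) && query.state === session.oauthState;

const emptySession = {};                      // Victim never visited /auth
const forgedQuery = { code: 'attacker-code' }; // Attacker omits state entirely

const naiveResult = naiveCheck(emptySession, forgedQuery);   // true: forged callback accepted
const strictResult = strictCheck(emptySession, forgedQuery); // false: forged callback rejected
```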

### 2. Using Predictable State

```javascript
// ❌ WRONG: Predictable state
const state = Date.now().toString(); // Attacker can predict!
```

```javascript
// ✅ CORRECT: Cryptographically random state
const state = crypto.randomBytes(16).toString('hex');
```
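A rough comparison of the two search spaces shows why this matters. The 10-second window is an illustrative assumption about how precisely an attacker can estimate when the victim started the flow.

```javascript
const crypto = require('crypto');

// Timestamp state: one candidate per millisecond in the (assumed) 10-second window
const windowMs = 10 * 1000;
const timestampCandidates = BigInt(windowMs); // 10000n

// Random state: 16 bytes = 128 bits, so 2^128 equally likely values
const STATE_BYTES = 16;
const randomCandidates = 2n ** BigInt(STATE_BYTES * 8);

// Hex encoding uses two characters per byte, so this string is 32 characters long
const state = crypto.randomBytes(STATE_BYTES).toString('hex');
```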

### 3. Reusing State

```javascript
// ❌ WRONG: Not deleting state after use
if (state === req.session.oauthState) {
  // State remains in session - can be reused!
}
```

```javascript
// ✅ CORRECT: Delete state after verification
if (state === req.session.oauthState) {
  delete req.session.oauthState; // One-time use
}
```
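Deleting the state blocks replays, but a state from an abandoned flow lives as long as the session. One way to limit that is an expiry, sketched here; the 10-minute lifetime, the `pendingState` key, and both function names are assumptions.

```javascript
const crypto = require('crypto');

const STATE_TTL_MS = 10 * 60 * 1000; // Assumption: 10 minutes to finish authorizing

// Hypothetical helper: store the state together with its expiry time
function issueState(session, now = Date.now()) {
  const value = crypto.randomBytes(16).toString('hex');
  session.pendingState = { value, expiresAt: now + STATE_TTL_MS };
  return value;
}

// Hypothetical helper: accept a state at most once, and only before it expires
function redeemState(session, received, now = Date.now()) {
  const pending = session.pendingState;
  delete session.pendingState;
  return Boolean(pending) && now < pending.expiresAt && received === pending.value;
}

const session = {};
const issued = issueState(session);
const firstUse = redeemState(session, issued); // true
const replay = redeemState(session, issued);   // false: already consumed
```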

## State + PKCE Together

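Use both: `state` rejects forged callbacks (CSRF), while PKCE makes an intercepted authorization code useless without the matching `code_verifier`.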

```javascript
app.get('/auth', (req, res) => {
  // Generate state (CSRF protection)
  const state = crypto.randomBytes(16).toString('hex');
  req.session.oauthState = state;
  
  // Generate PKCE (authorization code interception protection)
  const { code_verifier, code_challenge } = generatePKCE();
  req.session.pkceVerifier = code_verifier;
  
  const authURL = new URL('https://zoom.us/oauth/authorize');
  authURL.searchParams.set('response_type', 'code');
  authURL.searchParams.set('client_id', CLIENT_ID);
  authURL.searchParams.set('redirect_uri', REDIRECT_URI);
  authURL.searchParams.set('state', state); // CSRF protection
  authURL.searchParams.set('code_challenge', code_challenge); // PKCE
  authURL.searchParams.set('code_challenge_method', 'S256');
  
  res.redirect(authURL.toString());
});

app.get('/callback', async (req, res) => {
  const { code, state } = req.query;
  
  // Verify state (CSRF)
  if (state !== req.session.oauthState) {
    return res.status(403).send('CSRF detected');
  }
  
  // Exchange with code_verifier (PKCE)
  const code_verifier = req.session.pkceVerifier;
  const tokens = await exchangeCode(code, code_verifier);
  
  // Clean up
  delete req.session.oauthState;
  delete req.session.pkceVerifier;
});
```
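`generatePKCE()` is not defined above. A minimal sketch of it, assuming the `S256` method from RFC 7636 and a Node version that supports the `base64url` encoding; `toCodeChallenge` is a hypothetical name.

```javascript
const crypto = require('crypto');

// Hypothetical helper: S256 challenge = BASE64URL(SHA256(code_verifier))
function toCodeChallenge(code_verifier) {
  return crypto.createHash('sha256').update(code_verifier).digest('base64url');
}

function generatePKCE() {
  // 32 random bytes encode to 43 characters, the minimum verifier length
  const code_verifier = crypto.randomBytes(32).toString('base64url');
  return { code_verifier, code_challenge: toCodeChallenge(code_verifier) };
}
```

Only `code_challenge` goes in the authorize URL; `code_verifier` stays in the session until the token exchange.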

## Mobile Apps

Mobile apps without server-side sessions can keep the state in the device's secure storage:

```javascript
// Store state in secure storage
const state = generateRandomString();
await SecureStore.setItemAsync('oauth_state', state);

// Verify in callback
const storedState = await SecureStore.getItemAsync('oauth_state');
if (receivedState !== storedState) {
  throw new Error('CSRF detected');
}

// Clean up
await SecureStore.deleteItemAsync('oauth_state');
```
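`generateRandomString()` must not rely on `Math.random()`. One possible implementation uses Web Crypto's `getRandomValues`; the sketch borrows Node's `webcrypto` so it runs standalone, and assumes your mobile runtime offers an equivalent secure source (built in or via a polyfill).

```javascript
// Assumption: replace this import with your platform's getRandomValues provider
const { webcrypto } = require('crypto');

function generateRandomString(byteLength = 16) {
  const bytes = webcrypto.getRandomValues(new Uint8Array(byteLength));
  // Encode each byte as two hex characters so the result is URL-safe
  return Array.from(bytes, (byte) => byte.toString(16).padStart(2, '0')).join('');
}
```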

## Best Practices

1. **Always use state** for User OAuth and Device Flow
2. **Generate cryptographically random state** (not timestamps, sequential IDs)
3. **Store state server-side** in session (not client-side cookies)
4. **Delete state after verification** (one-time use)
5. **Combine with PKCE** for mobile/SPA apps

## Next Steps

- **Implement state + PKCE** → [../examples/pkce-implementation.md](../examples/pkce-implementation.md)
- **Understand PKCE** → [pkce.md](pkce.md)
- **Fix OAuth errors** → [../troubleshooting/common-errors.md](../troubleshooting/common-errors.md)
