# Token Lifecycle

Reliable integrations depend on knowing how Zoom OAuth tokens are issued, when they expire, how they are refreshed, and how they are revoked.

## Token Types

### Access Token
- **Purpose:** Authenticate API requests
- **Lifetime:** 1 hour (all OAuth flows)
- **Usage:** `Authorization: Bearer {access_token}` header
- **Format:** Opaque string (not JWT)

### Refresh Token
- **Purpose:** Obtain new access tokens without user re-authorization
- **Lifetime:** Varies by flow/account/app configuration; ~90 days is common for some user-based flows (treat as changeable behavior)
- **Availability:** S2S OAuth and Chatbot do NOT have refresh tokens
- **Rotation:** Each refresh returns a NEW refresh token (old one becomes invalid)

### Authorization Code
- **Purpose:** Temporary code exchanged for access token
- **Lifetime:** 5 minutes
- **Usage:** User OAuth and Device Flow only
- **One-time use:** Code becomes invalid after exchange
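
API requests and token requests use different `Authorization` schemes, which are easy to mix up. A minimal sketch of both headers; the helper names `bearerHeaders` and `tokenEndpointHeaders` are hypothetical:

```javascript
// Hypothetical helper: API requests carry the access token unchanged
const bearerHeaders = (accessToken) => ({
  'Authorization': `Bearer ${accessToken}`
});

// Hypothetical helper: token and revoke requests authenticate the app itself,
// using base64("client_id:client_secret") and a form-encoded body
const tokenEndpointHeaders = (clientId, clientSecret) => ({
  'Authorization': `Basic ${Buffer.from(`${clientId}:${clientSecret}`).toString('base64')}`,
  'Content-Type': 'application/x-www-form-urlencoded'
});
```

Refresh tokens and authorization codes go in the body of a token request, never in a `Bearer` header.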

---

## Expiration Summary

| Flow | Access Token | Refresh Token | Strategy |
|------|--------------|---------------|----------|
| **S2S OAuth** | 1 hour | None | Request new token before expiration |
| **User OAuth** | 1 hour | ~90 days (commonly) | Use refresh token to get new access token |
| **Device Flow** | 1 hour | ~90 days (commonly) | Use refresh token to get new access token |
| **Chatbot** | 1 hour | None | Request new token before expiration |
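
The strategy column determines the body of the renewal request. A minimal sketch, assuming S2S OAuth uses the `account_credentials` grant with an `account_id` and Chatbot uses the `client_credentials` grant; `buildRenewalBody` and the flow labels are hypothetical:

```javascript
// Hypothetical helper: returns the form-encoded body for POST /oauth/token
const buildRenewalBody = (flow, { accountId, refreshToken } = {}) => {
  switch (flow) {
    case 's2s':
      // Assumed grant type and parameter name for S2S OAuth
      return new URLSearchParams({
        grant_type: 'account_credentials',
        account_id: accountId
      }).toString();
    case 'chatbot':
      // Assumed grant type for Chatbot
      return new URLSearchParams({ grant_type: 'client_credentials' }).toString();
    case 'user':
    case 'device':
      // User-based flows cannot renew without a stored refresh token
      if (!refreshToken) throw new Error('No refresh token: user must re-authorize');
      return new URLSearchParams({
        grant_type: 'refresh_token',
        refresh_token: refreshToken
      }).toString();
    default:
      throw new Error(`Unknown flow: ${flow}`);
  }
};
```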

---

## S2S OAuth & Chatbot Token Lifecycle

### Timeline

```
┌────────────────────────────────────────────────────┐
│                                                    │
│  Token Request                                     │
│       │                                            │
│       v                                            │
│  [ Access Token Valid ]                            │
│                                                    │
│  ├───────────────────── 1 hour ──────────────────┤ │
│                                                    │
│                                           Token    │
│                                           Expires  │
│                                                │   │
│                                                v   │
│  Request New Token ───> [ New Access Token Valid ] │
│                                                    │
└────────────────────────────────────────────────────┘
```

### Strategy: Cache with TTL

```javascript
const redis = require('redis');
const client = redis.createClient();

const getToken = async () => {
  // Check cache first
  let token = await client.get('zoom_access_token');
  
  if (!token) {
    // Request new token
    const response = await axios.post('https://zoom.us/oauth/token', ...);
    const { access_token, expires_in } = response.data;
    
    // Cache with TTL (10 second buffer before actual expiration)
    await client.setex('zoom_access_token', expires_in - 10, access_token);
    
    token = access_token;
  }
  
  return token;
};
```

**Key Points:**
- ✅ Cache the token in Redis with a TTL slightly shorter than `expires_in`
- ✅ Use a 10-second buffer so a cached token does not expire while a request is in flight
- ✅ Share a single token across all requests
- ❌ Do NOT request new token on every API call
- ❌ Do NOT try to "refresh" (no refresh token exists)
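
For a single process, the same strategy works without Redis. This sketch swaps in an in-memory cache and also shares one pending request among concurrent callers; `createTokenCache` and the injected `requestToken` function (assumed to resolve to `{ access_token, expires_in }`) are hypothetical:

```javascript
const BUFFER_MS = 10 * 1000; // 10-second buffer before actual expiration

// Hypothetical helper: `now` is injectable so expiry can be tested
const createTokenCache = (requestToken, now = Date.now) => {
  let cached = null;  // { token, expiresAt }
  let pending = null; // Promise for the request currently in flight

  return async () => {
    if (cached && now() < cached.expiresAt) return cached.token;

    // Concurrent cache misses wait on the same request
    if (!pending) {
      pending = requestToken()
        .then(({ access_token, expires_in }) => {
          // expires_in is in seconds; now() is in milliseconds
          cached = {
            token: access_token,
            expiresAt: now() + expires_in * 1000 - BUFFER_MS
          };
          return access_token;
        })
        .finally(() => { pending = null; });
    }
    return pending;
  };
};
```

An in-memory cache is not shared across instances, so multi-instance deployments still need a shared store such as Redis.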

---

## User OAuth & Device Flow Token Lifecycle

### Timeline

```
User Authorizes
       │
       v
[ Access Token #1 Valid ]
[ Refresh Token #1 Valid ]
       │
       │  1 hour
       v
Access Token #1 Expires
       │
       v
Refresh Request (sends Refresh Token #1, which becomes invalid)
       │
       v
[ Access Token #2 Valid ]
[ Refresh Token #2 Valid ]
       │
       │  1 hour
       v
Access Token #2 Expires
       │
       v
Refresh Request (sends Refresh Token #2, which becomes invalid)
       │
       v
... Continue refreshing with the latest refresh token ...

If the latest refresh token expires (~90 days, commonly):
  → User must re-authorize (restart OAuth flow)
```

### Strategy: Auto-Refresh Middleware

```javascript
const axios = require('axios');
const qs = require('qs');

// Assumed environment variable names
const { CLIENT_ID, CLIENT_SECRET } = process.env;

// getUserTokens and updateUserTokens are your own database helpers;
// token_expiry is stored as a millisecond timestamp
const tokenMiddleware = async (req, res, next) => {
  try {
    const userId = req.session.userId;

    // Get user's tokens from database
    let { access_token, refresh_token, token_expiry } = await getUserTokens(userId);

    // Check if access token is expired or will expire soon (5-minute buffer)
    const now = Date.now();
    const expiresIn = token_expiry - now;

    if (expiresIn < 300000) { // Less than 5 minutes remaining
      // Refresh the token
      const response = await axios.post(
        'https://zoom.us/oauth/token',
        qs.stringify({
          grant_type: 'refresh_token',
          refresh_token: refresh_token
        }),
        {
          headers: {
            'Authorization': `Basic ${Buffer.from(
              `${CLIENT_ID}:${CLIENT_SECRET}`
            ).toString('base64')}`,
            'Content-Type': 'application/x-www-form-urlencoded'
          }
        }
      );

      const { access_token: new_access_token, refresh_token: new_refresh_token, expires_in } = response.data;

      // CRITICAL: Update BOTH tokens in database
      await updateUserTokens(userId, {
        access_token: new_access_token,
        refresh_token: new_refresh_token, // NEW refresh token
        token_expiry: now + (expires_in * 1000) // expires_in is in seconds
      });

      access_token = new_access_token;
    }

    // Attach token to request
    req.zoomToken = access_token;
    next();
  } catch (error) {
    // Forward database and refresh failures to the Express error handler
    next(error);
  }
};
```

**Key Points:**
- ✅ Refresh BEFORE token expires (5-minute buffer recommended)
- ✅ **ALWAYS save the NEW refresh token** (old one becomes invalid)
- ✅ Store tokens per user in database
- ✅ Encrypt tokens at rest (AES-256 minimum)
- ❌ Do NOT reuse the old refresh token after a refresh
- ❌ Do NOT rely on API 401 errors as the only trigger for a refresh
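
Two concurrent requests for the same user can both see an expiring token and send the same refresh token; once the first refresh rotates it, the second is using an invalid one. A minimal single-flight sketch for one process; `refreshOncePerUser` and the injected `refreshAndStore` function (assumed to read the stored refresh token, refresh, save both tokens, and resolve to the new access token) are hypothetical:

```javascript
// userId -> Promise for the refresh currently in flight
const inFlight = new Map();

// Hypothetical helper: concurrent callers for one user share a single refresh
const refreshOncePerUser = (userId, refreshAndStore) => {
  if (!inFlight.has(userId)) {
    const pending = refreshAndStore(userId)
      .finally(() => inFlight.delete(userId)); // Allow the next refresh, even after a failure
    inFlight.set(userId, pending);
  }
  return inFlight.get(userId);
};
```

The `Map` is local to one process. Multiple instances would need a shared lock instead, such as a database row lock on the user's token record.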

---

## Refresh Token Rotation

**CRITICAL:** Zoom rotates refresh tokens on every refresh.

### What Happens During Refresh

```
Before Refresh:
  access_token: "abc123"  (expired)
  refresh_token: "xyz789" (valid)

Request:
  POST /oauth/token
  grant_type=refresh_token
  refresh_token=xyz789

Response:
  {
    "access_token": "def456",      // NEW access token
    "refresh_token": "uvw012",     // NEW refresh token
    "expires_in": 3600
  }

After Refresh:
  access_token: "def456"  (valid for 1 hour)
  refresh_token: "uvw012" (lifetime varies; ~90 days is common)
  
  OLD refresh_token "xyz789" is NOW INVALID
```
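
Rotation can be reproduced locally to test your storage logic. The sketch below is a hypothetical test double, not Zoom's implementation; `createFakeTokenServer` and the generated token values are made up for illustration:

```javascript
// Hypothetical test double: accepts only the most recently issued refresh token
const createFakeTokenServer = (initialRefreshToken) => {
  let current = initialRefreshToken;
  let counter = 0;

  return (refreshToken) => {
    if (refreshToken !== current) throw new Error('Invalid refresh token');
    counter += 1;
    current = `refresh-${counter}`; // Rotate: the submitted token is now invalid
    return {
      access_token: `access-${counter}`,
      refresh_token: current,
      expires_in: 3600
    };
  };
};

const refresh = createFakeTokenServer('xyz789');
const first = refresh('xyz789');             // Succeeds and rotates
const second = refresh(first.refresh_token); // Succeeds with the NEW refresh token
// Calling refresh('xyz789') again would throw
```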

### Common Mistake

```javascript
// ❌ WRONG: Not saving new refresh token
const response = await refreshToken(old_refresh_token);
const { access_token } = response.data; // Only saving access token

await updateUserTokens(userId, { access_token }); // Refresh token not updated!

// Next refresh will fail with error 4735 "Invalid refresh token"
```

```javascript
// ✅ CORRECT: Saving both tokens
const response = await refreshToken(old_refresh_token);
const { access_token, refresh_token } = response.data;

await updateUserTokens(userId, {
  access_token,
  refresh_token // MUST save new refresh token
});
```
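
One way to make this mistake harder is to route every token response through a single mapping function. A minimal sketch; `toTokenRecord` is hypothetical, and it assumes `token_expiry` is stored as a millisecond timestamp:

```javascript
// Hypothetical helper: builds the record to persist after an exchange or refresh
const toTokenRecord = (data, now = Date.now()) => {
  const { access_token, refresh_token, expires_in } = data;

  // Fail loudly rather than overwrite stored tokens with a partial record
  if (!access_token || !refresh_token) {
    throw new Error('Token response is missing access_token or refresh_token');
  }

  return {
    access_token,
    refresh_token,
    token_expiry: now + expires_in * 1000 // Seconds to milliseconds
  };
};
```

Usage: `await updateUserTokens(userId, toTokenRecord(response.data));`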

---

## Authorization Code Expiration

**Lifetime:** 5 minutes

### Timeline

```
User Clicks "Allow"
       │
       v
Authorization Code Issued (expires in 5 minutes)
       │
       │  ← Exchange code for token within 5 minutes
       v
[ Access Token + Refresh Token ]

If code not exchanged within 5 minutes:
  → Error 4733 "Invalid authorization code"
  → User must re-authorize
```

### Implementation

```javascript
app.get('/callback', async (req, res) => {
  const { code } = req.query;
  
  try {
    // Exchange code for token IMMEDIATELY
    const response = await axios.post('https://zoom.us/oauth/token', {
      grant_type: 'authorization_code',
      code: code,
      redirect_uri: process.env.REDIRECT_URI
    }, ...);
    
    // Store tokens
    await saveTokens(response.data);
    
  } catch (error) {
    if (error.response?.data?.error === 'invalid_grant') {
      // Code expired (4733) or already used
      res.send('Authorization code expired. Please re-authorize.');
    }
  }
});
```

**Key Points:**
- ✅ Exchange the authorization code **immediately** upon receiving it
- ✅ Treat authorization codes as one-time use
- ❌ Do NOT cache or store authorization codes
- ❌ Do NOT delay token exchange

---

## Token Revocation

### When Tokens Become Invalid

1. **User re-authorizes your app:**
   - All previous tokens for that user become invalid
   - New tokens are issued

2. **User removes your app:**
   - All tokens for that user become invalid
   - User must re-authorize to grant access again

3. **Explicit revocation:**
   - Your app calls the `https://zoom.us/oauth/revoke` endpoint
   - Tokens become invalid immediately

4. **Refresh token expires (lifetime varies):**
   - Your app can no longer obtain new access tokens for that user
   - User must re-authorize

### Revoke Token API

```javascript
const revokeToken = async (access_token) => {
  await axios.post(
    'https://zoom.us/oauth/revoke',
    qs.stringify({
      token: access_token
    }),
    {
      headers: {
        'Authorization': `Basic ${Buffer.from(
          `${CLIENT_ID}:${CLIENT_SECRET}`
        ).toString('base64')}`,
        'Content-Type': 'application/x-www-form-urlencoded'
      }
    }
  );
  
  // Token is now revoked
  // Delete from database
  await deleteUserTokens(userId);
};
```

**What Gets Revoked:**
- Access token becomes invalid immediately
- Refresh token becomes invalid immediately
- All API requests with revoked token return 401

---

## Error Codes

| Code | Error | Meaning | Action |
|------|-------|---------|--------|
| **4733** | Invalid authorization code | Code expired (5 min) or already used | User must re-authorize |
| **4735** | Invalid refresh token | Refresh token expired or rotated | User must re-authorize |
| **4741** | Token has been revoked | Token was explicitly revoked | User must re-authorize |
| **401** | Unauthorized | Access token expired or invalid | Refresh token (if available) or re-authorize |
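
The table can be encoded as one decision function. A minimal sketch; `recoveryAction`, its input fields, and the returned labels are hypothetical, and it assumes you have already extracted the numeric code from the error response. It adds one case: if another request already stored a newer refresh token, retrying with it can avoid a re-authorization.

```javascript
// Hypothetical helper: maps a failure to the next step
const recoveryAction = ({ zoomCode, httpStatus, userBased, newerRefreshTokenStored = false }) => {
  // Expired or reused code, or revoked token: only the user can grant access again
  if (zoomCode === 4733 || zoomCode === 4741) return 'reauthorize';

  // Stale refresh token: recoverable only if a newer one was saved
  if (zoomCode === 4735) {
    return newerRefreshTokenStored ? 'retry-refresh' : 'reauthorize';
  }

  // Expired access token: S2S and Chatbot have no refresh token to use
  if (httpStatus === 401) return userBased ? 'refresh' : 'request-new-token';

  return 'rethrow'; // Not a token problem covered by the table
};
```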

---

## Best Practices

### 1. Cache S2S Tokens

```javascript
// ✅ Cache in Redis with TTL
await redis.setex('zoom_token', expires_in - 10, access_token);
```

```javascript
// ❌ Request new token on every API call
const token = await getToken(); // Every time? No!
await makeAPIRequest(token);
```

### 2. Refresh BEFORE Expiration

```javascript
// ✅ Refresh with buffer (5 minutes before expiry)
if (expiresIn < 300000) {
  await refreshToken();
}
```

```javascript
// ❌ Wait for 401 error
try {
  await makeAPIRequest(token);
} catch (err) {
  if (err.status === 401) {
    await refreshToken(); // Too late!
  }
}
```
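
A 401 can still occur despite proactive refresh, so a single retry is a reasonable fallback. A minimal sketch, assuming axios-style errors (`err.response.status`); `callWithRetry`, `call`, `getValidToken`, and `forceRefresh` are hypothetical:

```javascript
// Hypothetical helper:
//   getValidToken() applies the proactive expiry buffer
//   forceRefresh() obtains, stores, and returns a new access token
const callWithRetry = async (call, getValidToken, forceRefresh) => {
  const token = await getValidToken();
  try {
    return await call(token);
  } catch (err) {
    if (err.response?.status !== 401) throw err; // Assumed axios error shape
    // Retry exactly once; a second failure propagates to the caller
    return call(await forceRefresh());
  }
};
```

Limiting the retry to one attempt avoids a loop when the token was revoked and the user must re-authorize.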

### 3. Always Save New Refresh Token

```javascript
// ✅ Update both tokens
const { access_token, refresh_token } = await refresh();
await saveTokens({ access_token, refresh_token });
```

```javascript
// ❌ Only save access token
const { access_token } = await refresh();
await saveTokens({ access_token }); // Refresh token not saved!
```

### 4. Encrypt Tokens at Rest

```javascript
// ✅ Encrypt before storing
const encrypted = encrypt(access_token, CIPHER_KEY);
await db.query('UPDATE users SET token = ? WHERE id = ?', [encrypted, userId]);
```

```javascript
// ❌ Store in plain text
await db.query('UPDATE users SET token = ? WHERE id = ?', [access_token, userId]);
```
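
`encrypt` is not defined above. One possible implementation uses AES-256-GCM from Node's built-in `crypto` module; the choice of GCM, the `iv.tag.ciphertext` storage format, the `decrypt` helper, and a 32-byte `Buffer` key are assumptions:

```javascript
const crypto = require('crypto');

// Assumes `key` is a 32-byte Buffer loaded from a secret store
const encrypt = (plaintext, key) => {
  const iv = crypto.randomBytes(12); // Fresh IV per message; never reuse one with the same key
  const cipher = crypto.createCipheriv('aes-256-gcm', key, iv);
  const ciphertext = Buffer.concat([cipher.update(plaintext, 'utf8'), cipher.final()]);

  // Assumed storage format: base64(iv).base64(authTag).base64(ciphertext)
  return [iv, cipher.getAuthTag(), ciphertext]
    .map((part) => part.toString('base64'))
    .join('.');
};

// Hypothetical counterpart: throws if the key is wrong or the data was modified
const decrypt = (stored, key) => {
  const [iv, tag, ciphertext] = stored.split('.').map((part) => Buffer.from(part, 'base64'));
  const decipher = crypto.createDecipheriv('aes-256-gcm', key, iv);
  decipher.setAuthTag(tag);
  return Buffer.concat([decipher.update(ciphertext), decipher.final()]).toString('utf8');
};
```

GCM authenticates the ciphertext, so a tampered database value fails to decrypt instead of yielding a corrupted token. Apply the same treatment to refresh tokens.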

### 5. Handle Revocation Gracefully

```javascript
// ✅ Detect revoked tokens and prompt re-auth
if (error.code === 4741) {
  await deleteUserTokens(userId);
  res.redirect('/auth'); // Re-authorize
}
```

---

## Debugging Token Issues

### Symptom: "Token expired" immediately after getting it

**Cause:** Server clock is incorrect

**Solution:**
```bash
# Sync server time
sudo ntpdate -s time.nist.gov
```
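
To confirm clock drift before changing anything, compare local time with the HTTP `Date` header of a recent response. A minimal sketch, assuming the response includes that header; `clockSkewSeconds` is hypothetical:

```javascript
// Hypothetical helper: positive result means the local clock is ahead of the remote one
const clockSkewSeconds = (dateHeader, now = Date.now()) => {
  const remote = Date.parse(dateHeader);
  if (Number.isNaN(remote)) throw new Error('Missing or unparseable Date header');
  return Math.round((now - remote) / 1000);
};
```

With axios, pass `response.headers.date`. The header has one-second resolution and includes network latency, so only differences well beyond a few seconds are meaningful.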

### Symptom: Refresh fails with "Invalid refresh token" (4735)

**Cause:** Using old refresh token after it was rotated

**Solution:**
- Check database: Are you saving the NEW refresh token?
- Check code: Are you updating BOTH access_token AND refresh_token?

### Symptom: Authorization code fails with "Invalid grant" (4733)

**Cause:** Code expired (5 minutes passed) or already used

**Solution:**
- Exchange code immediately in callback
- Codes are one-time use (don't cache)

### Symptom: All tokens revoked unexpectedly

**Cause:** User re-authorized your app or removed it

**Solution:**
- Detect 401/4741 errors
- Prompt user to re-authorize

---

## Next Steps

- **Implement auto-refresh** → [../examples/token-refresh.md](../examples/token-refresh.md)
- **Fix token errors** → [../troubleshooting/token-issues.md](../troubleshooting/token-issues.md)
- **Understand OAuth flows** → [oauth-flows.md](oauth-flows.md)
