# Device Flow

See [../concepts/oauth-flows.md](../concepts/oauth-flows.md) and the official Zoom sample repositories listed below for implementation details.

Official sample repositories:
- https://github.com/zoom/oauth-sample-app
- https://github.com/zoom/server-to-server-oauth-token
- https://github.com/zoom/server-to-server-oauth-starter-api
- https://github.com/zoom/user-level-oauth-starter
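
As a minimal sketch of the token-polling step in a device flow, the example below follows the generic OAuth 2.0 Device Authorization Grant (RFC 8628); it is not taken from the Zoom samples. It assumes the token endpoint returns the standard RFC 8628 error codes in an `error` field. `poll_for_token`, `request_token`, and `DeviceFlowError` are hypothetical names, so check the endpoint URL, client authentication, and response fields against the references above.

```python
import time
from typing import Any, Callable, Dict

DEVICE_GRANT_TYPE = "urn:ietf:params:oauth:grant-type:device_code"  # RFC 8628


class DeviceFlowError(Exception):
    """Hypothetical error type for failures that end the device flow."""


def poll_for_token(
    request_token: Callable[[Dict[str, str]], Dict[str, Any]],
    device_code: str,
    expires_in: float,
    interval: float = 5,  # RFC 8628 default when the server sends no interval
    sleep: Callable[[float], None] = time.sleep,
    clock: Callable[[], float] = time.monotonic,
) -> Dict[str, Any]:
    """Hypothetical helper: poll until the user approves, denies, or time runs out.

    Assumption: request_token POSTs the given parameters to the token endpoint,
    handles client authentication, and returns the parsed JSON body for both
    success and error responses.
    """
    deadline = clock() + expires_in
    while True:
        sleep(interval)
        if clock() >= deadline:
            # The device code has expired locally; the flow must be restarted.
            raise DeviceFlowError("expired_token")

        response = request_token(
            {"grant_type": DEVICE_GRANT_TYPE, "device_code": device_code}
        )
        if "access_token" in response:
            return response

        # Assumption: errors use the RFC 8628 codes in an "error" field.
        error = response.get("error")
        if error == "authorization_pending":
            continue  # The user has not finished approving yet.
        if error == "slow_down":
            interval += 5  # RFC 8628: add 5 seconds for all later requests.
            continue
        # access_denied, expired_token, and anything unrecognized are terminal.
        raise DeviceFlowError(error or "unknown_error")
```

The `device_code`, `expires_in`, and `interval` values would come from the initial device authorization response, which also carries the user code and verification URI to show the user. Passing in `request_token`, `sleep`, and `clock` keeps the loop independent of any HTTP client and lets it be tested without real delays.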
