# PKCE Implementation

For details on implementing PKCE (Proof Key for Code Exchange), see [../concepts/oauth-flows.md](../concepts/oauth-flows.md) and the official Zoom samples listed below.

Official sample repositories:
- https://github.com/zoom/oauth-sample-app
- https://github.com/zoom/server-to-server-oauth-token
- https://github.com/zoom/server-to-server-oauth-starter-api
- https://github.com/zoom/user-level-oauth-starter
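
As a starting point before reading the samples, here is a minimal sketch of the PKCE-specific steps using the `S256` method from RFC 7636: generate a `code_verifier`, derive the `code_challenge`, send the challenge in the authorization request, and send the verifier in the token request. It is not taken from the Zoom samples. The authorize URL, client ID, and redirect URI are assumptions, and all function names are hypothetical helpers.

```python
import base64
import hashlib
import secrets
from urllib.parse import urlencode

# Assumption: authorization endpoint; confirm it against Zoom's OAuth docs.
AUTHORIZE_URL = "https://zoom.us/oauth/authorize"


def create_code_verifier() -> str:
    """Hypothetical helper: return a random 43-character verifier."""
    # 32 random bytes encode to 43 base64url characters, the RFC 7636 minimum.
    return secrets.token_urlsafe(32)


def code_challenge_s256(verifier: str) -> str:
    """Hypothetical helper: BASE64URL(SHA256(verifier)) without padding."""
    digest = hashlib.sha256(verifier.encode("ascii")).digest()
    return base64.urlsafe_b64encode(digest).rstrip(b"=").decode("ascii")


def build_authorize_url(client_id: str, redirect_uri: str,
                        state: str, verifier: str) -> str:
    """Hypothetical helper: the URL carries the challenge, never the verifier."""
    query = urlencode({
        "response_type": "code",
        "client_id": client_id,
        "redirect_uri": redirect_uri,
        "state": state,
        "code_challenge": code_challenge_s256(verifier),
        "code_challenge_method": "S256",
    })
    return f"{AUTHORIZE_URL}?{query}"


def build_token_request_body(code: str, redirect_uri: str, verifier: str) -> str:
    """Hypothetical helper: form-encoded body for the code-for-token exchange."""
    # Client identification/authentication is omitted; it depends on app type.
    return urlencode({
        "grant_type": "authorization_code",
        "code": code,
        "redirect_uri": redirect_uri,
        "code_verifier": verifier,
    })


if __name__ == "__main__":
    verifier = create_code_verifier()  # keep private until the token request
    state = secrets.token_urlsafe(16)  # compare with the value on the callback
    # Assumption: placeholder client ID and redirect URI.
    print(build_authorize_url("YOUR_CLIENT_ID", "https://example.com/callback",
                              state, verifier))
```

Generate a fresh verifier and `state` for each authorization attempt and store them with that session. The server recomputes the challenge from the verifier during the token exchange, so an intercepted authorization code cannot be redeemed without the verifier.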
