# Server-to-Server (S2S) OAuth Basic

See [../concepts/oauth-flows.md](../concepts/oauth-flows.md) and the official Zoom samples for implementation details.

Official sample repositories:
- https://github.com/zoom/oauth-sample-app
- https://github.com/zoom/server-to-server-oauth-token
- https://github.com/zoom/server-to-server-oauth-starter-api
- https://github.com/zoom/user-level-oauth-starter
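
As a quick orientation before reading the samples, here is a minimal sketch of the basic S2S token request. It is not taken from those repositories. It assumes the token endpoint is `https://zoom.us/oauth/token`, the grant type is `account_credentials` with an `account_id` parameter, the client credentials are sent with HTTP Basic authentication, and the JSON response contains an `access_token` field. Confirm these against the official samples. The function names are hypothetical.

```python
import base64
import json
import urllib.parse
import urllib.request

# Assumption: token endpoint for the Server-to-Server OAuth flow.
TOKEN_URL = "https://zoom.us/oauth/token"


def build_token_request(account_id, client_id, client_secret):
    """Hypothetical helper: build (but do not send) the token request."""
    # Assumption: HTTP Basic auth, i.e. base64 of "client_id:client_secret".
    raw = f"{client_id}:{client_secret}".encode("utf-8")
    credentials = base64.b64encode(raw).decode("ascii")

    # Assumption: grant type and parameter names, sent as a form-encoded body.
    body = urllib.parse.urlencode({
        "grant_type": "account_credentials",
        "account_id": account_id,
    }).encode("ascii")

    return urllib.request.Request(
        TOKEN_URL,
        data=body,
        method="POST",
        headers={
            "Authorization": f"Basic {credentials}",
            "Content-Type": "application/x-www-form-urlencoded",
        },
    )


def fetch_access_token(account_id, client_id, client_secret):
    """Hypothetical helper: send the request and return the access token."""
    request = build_token_request(account_id, client_id, client_secret)
    # urlopen raises urllib.error.HTTPError on 4xx/5xx responses.
    with urllib.request.urlopen(request, timeout=10) as response:
        # Assumption: the JSON response has an "access_token" field.
        return json.load(response)["access_token"]
```

Building the request separately from sending it lets you check the headers and body without network access or real credentials. The sketch omits token caching and retries, and the client secret should stay on the server.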
