# S2S OAuth with Redis Caching (Production Pattern)

Production-ready Server-to-Server OAuth implementation with Redis token caching and auto-refresh middleware.

## Architecture

```
Express App
    ↓
tokenCheck Middleware (automatic token management)
    ↓
Redis Cache (TTL-based expiration)
    ↓
Zoom API Routes (protected)
```

## Complete Implementation

### 1. Dependencies

```bash
npm install express redis axios query-string dotenv
```

### 2. Redis Configuration

```javascript
// configs/redis.js
const redis = require('redis');

// REDIS_URL takes precedence; the fallback is a placeholder to replace with your host
const fallbackUrl = 'redis://YOUR_REDIS_HOST:6379';
const url = process.env.REDIS_URL || fallbackUrl;

const client = redis.createClient({ url });

const logError = (err) => {
  console.error('Redis error:', err);
};

const logConnected = () => {
  console.log('Connected to Redis');
};

client.on('error', logError);
client.on('connect', logConnected);

// Exported unconnected; index.js calls connect() at startup
module.exports = client;
```

### 3. Token Utilities

```javascript
// utils/token.js
const axios = require('axios');
const qs = require('query-string');

// Read once when this module loads, so dotenv must be configured before it is required
const ZOOM_ACCOUNT_ID = process.env.ZOOM_ACCOUNT_ID;
const ZOOM_CLIENT_ID = process.env.ZOOM_CLIENT_ID;
const ZOOM_CLIENT_SECRET = process.env.ZOOM_CLIENT_SECRET;

/**
 * Requests a new access token from Zoom using the account_credentials grant.
 *
 * @returns {Promise<object>} Token response body: { access_token, expires_in, scope }
 * @throws {Error} "Token request failed: <detail>" when the request fails
 */
const getToken = async () => {
  // HTTP Basic credentials: base64("client_id:client_secret")
  const credentials = Buffer.from(
    `${ZOOM_CLIENT_ID}:${ZOOM_CLIENT_SECRET}`
  ).toString('base64');

  try {
    const response = await axios.post(
      'https://zoom.us/oauth/token',
      qs.stringify({
        grant_type: 'account_credentials',
        account_id: ZOOM_ACCOUNT_ID
      }),
      {
        headers: {
          'Authorization': `Basic ${credentials}`,
          'Content-Type': 'application/x-www-form-urlencoded'
        }
      }
    );

    return response.data; // { access_token, expires_in, scope }
  } catch (error) {
    // Prefer the OAuth error body's `reason`, then `message`, then the transport error.
    const body = error.response?.data;
    const detail = body?.reason || body?.message || error.message;
    throw new Error(`Token request failed: ${detail}`);
  }
};

const setToken = async (redis, { access_token, expires_in }) => {
  // Cache with TTL (10 second buffer before actual expiration)
  await redis.setex('access_token', expires_in - 10, access_token);
};

// Consumed by middlewares/tokenCheck.js
exports.getToken = getToken;
exports.setToken = setToken;
```

### 4. Token Check Middleware

```javascript
// middlewares/tokenCheck.js
const redis = require('../configs/redis');
const { getToken, setToken } = require('../utils/token');

/**
 * Express middleware that makes a Zoom access token available to route handlers.
 * Uses the token cached in Redis, or requests and caches a new one on a miss.
 * It authenticates this server to Zoom; it does not authenticate the incoming caller.
 *
 * @param {object} req - Receives `headerConfig` with the Bearer Authorization header
 * @param {object} res - Sent 401 if the token response has `error`, 500 on any thrown failure
 * @param {Function} next - Called only once a token is available
 */
const tokenCheck = async (req, res, next) => {
  let token;

  try {
    // Inside the try so a Redis failure produces an error response, not a rejected promise
    token = await redis.get('access_token');

    // Redis returns null if key doesn't exist
    if (!token) {
      const { access_token, expires_in, error } = await getToken();

      if (error) {
        return res.status(401).json({
          message: `Authentication failed: ${error.message}`
        });
      }

      // Cache token
      await setToken(redis, { access_token, expires_in });
      token = access_token;
    }
  } catch (err) {
    return res.status(500).json({
      message: 'Token generation failed',
      error: err.message
    });
  }

  // Attach token to request for route handlers
  req.headerConfig = {
    headers: {
      Authorization: `Bearer ${token}`
    }
  };

  next();
};

// Mounted in front of the API routers in index.js
exports.tokenCheck = tokenCheck;
```

### 5. Main Application

```javascript
// index.js
require('dotenv').config();

const express = require('express');
const redis = require('./configs/redis');
const { tokenCheck } = require('./middlewares/tokenCheck');

const app = express();
const PORT = process.env.PORT || 8080;

// Connect to Redis; every API route depends on it, so exit if the connection attempt is rejected
redis.connect().catch((err) => {
  console.error('Failed to connect to Redis:', err);
  process.exit(1);
});

// Add global middlewares
app.use(express.json());

// Apply tokenCheck to all API routes
// (only routes/api/users is shown in this guide; create routes/api/meetings yourself)
app.use('/api/users', tokenCheck, require('./routes/api/users'));
app.use('/api/meetings', tokenCheck, require('./routes/api/meetings'));

// Keep the server handle so it can be closed on shutdown
const server = app.listen(PORT, () => {
  console.log(`Server listening on port ${PORT}`);
});

// Graceful shutdown
const cleanup = async () => {
  console.log('Shutting down gracefully...');
  await redis.del('access_token'); // Clear cached token
  server.close(() => {
    redis.quit(() => process.exit());
  });
};

// Run the same shutdown routine for both termination signals
for (const signal of ['SIGTERM', 'SIGINT']) {
  process.on(signal, cleanup);
}
```

### 6. Example API Route

```javascript
// routes/api/users.js
const express = require('express');
const axios = require('axios');
const router = express.Router();

const ZOOM_API_BASE = 'https://api.zoom.us/v2';

/**
 * Sends a JSON error, forwarding Zoom's status and body when a response exists.
 *
 * @param {object} res - Express response
 * @param {string} message - Summary of the failed operation
 * @param {Error} error - Error thrown by axios
 */
const sendError = (res, message, error) => {
  res.status(error.response?.status || 500).json({
    message,
    error: error.response?.data || error.message
  });
};

// List users
router.get('/', async (req, res) => {
  try {
    const response = await axios.get(
      `${ZOOM_API_BASE}/users`,
      req.headerConfig // Token from middleware
    );
    res.json(response.data);
  } catch (error) {
    sendError(res, 'Failed to list users', error);
  }
});

// Get user
router.get('/:userId', async (req, res) => {
  try {
    // userId is caller-controlled: encode it so "/", "?" or "#" cannot
    // redirect the request (and the token) to a different Zoom endpoint
    const userId = encodeURIComponent(req.params.userId);
    const response = await axios.get(
      `${ZOOM_API_BASE}/users/${userId}`,
      req.headerConfig
    );
    res.json(response.data);
  } catch (error) {
    sendError(res, 'Failed to get user', error);
  }
});

module.exports = router;
```

### 7. Environment Variables

```bash
# .env
# Contains secrets: keep this file out of version control
# Zoom credentials read by utils/token.js
ZOOM_ACCOUNT_ID=your_account_id
ZOOM_CLIENT_ID=your_client_id
ZOOM_CLIENT_SECRET=your_client_secret
# Redis connection string read by configs/redis.js
REDIS_URL=redis://YOUR_REDIS_HOST:6379
# HTTP port read by index.js (defaults to 8080 when unset)
PORT=8080
```

## How It Works

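1. **Request arrives** at a route mounted behind `tokenCheck` (e.g., `GET /api/users`). Note that `tokenCheck` only obtains the Zoom token; add your own middleware to authenticate callers.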
2. **tokenCheck middleware** runs:
   - Checks Redis for cached token
   - If missing: Requests new token from Zoom
   - Caches token with TTL (expires_in - 10 seconds)
3. **Token attached** to `req.headerConfig`
4. **Route handler** makes API request with token
5. **Token auto-refreshes** on demand: once the Redis TTL expires, the next request finds no cached token and fetches a new one

## Benefits

✅ **Automatic token management** - No manual refresh logic
✅ **Single token for all requests** - Account-wide access
✅ **TTL-based expiration** - Redis handles cleanup
✅ **10-second buffer** - Prevents race conditions
✅ **Graceful shutdown** - Clears token on exit

## Testing

```bash
# Start Redis
docker run -d -p 6379:6379 redis

# Start app
npm start

# Test endpoints
API_BASE_URL="http://YOUR_API_HOST:8080"
curl "$API_BASE_URL/api/users"
```

## Docker Deployment

```dockerfile
# Dockerfile
FROM node:18
WORKDIR /app
# Copy the manifests first so the install layer is reused until they change
COPY package*.json ./
RUN npm install
# Copies the whole build context: list .env and node_modules in .dockerignore
COPY . .
CMD ["node", "index.js"]
```

```yaml
# docker-compose.yml
version: '3.8'
services:
  redis:
    image: redis:7-alpine
    ports:
      - "6379:6379"
  
  app:
    build: .
    ports:
      - "8080:8080"
    environment:
      - ZOOM_ACCOUNT_ID=${ZOOM_ACCOUNT_ID}
      - ZOOM_CLIENT_ID=${ZOOM_CLIENT_ID}
      - ZOOM_CLIENT_SECRET=${ZOOM_CLIENT_SECRET}
      - REDIS_URL=redis://redis:6379
    depends_on:
      - redis
```

## Related

- **S2S OAuth flow** → [../concepts/oauth-flows.md#server-to-server-s2s-oauth](../concepts/oauth-flows.md#server-to-server-s2s-oauth)
- **Token lifecycle** → [../concepts/token-lifecycle.md](../concepts/token-lifecycle.md)
