# Token Refresh

See [../concepts/oauth-flows.md](../concepts/oauth-flows.md) and the official Zoom samples for implementation details.

Official sample repositories:
- https://github.com/zoom/oauth-sample-app
- https://github.com/zoom/server-to-server-oauth-token
- https://github.com/zoom/server-to-server-oauth-starter-api
- https://github.com/zoom/user-level-oauth-starter
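
As a quick orientation before reading the samples, here is a minimal sketch of a standard OAuth 2.0 `refresh_token` grant (RFC 6749, section 6), for flows that issue a refresh token. It is not taken from the repositories listed. The token URL, HTTP Basic client authentication, the response field names, and the 60-second margin are assumptions to check against Zoom's current documentation. The helpers `build_refresh_request`, `send_request`, and `ensure_fresh` and the `tokens` dict layout are hypothetical.

```python
import base64
import json
import time
import urllib.parse
import urllib.request

# Assumption: verify this endpoint against Zoom's current OAuth documentation.
TOKEN_URL = "https://zoom.us/oauth/token"


def build_refresh_request(client_id, client_secret, refresh_token):
    """Hypothetical helper: build a form-encoded refresh_token grant request."""
    # Assumption: the client authenticates with HTTP Basic (client_id:client_secret).
    credentials = base64.b64encode(f"{client_id}:{client_secret}".encode()).decode()
    body = urllib.parse.urlencode(
        {"grant_type": "refresh_token", "refresh_token": refresh_token}
    ).encode()
    return urllib.request.Request(
        TOKEN_URL,
        data=body,
        method="POST",
        headers={
            "Authorization": f"Basic {credentials}",
            "Content-Type": "application/x-www-form-urlencoded",
        },
    )


def send_request(request):
    """Hypothetical helper: send the request and parse the JSON reply."""
    # urlopen raises urllib.error.HTTPError if the server rejects the grant.
    with urllib.request.urlopen(request, timeout=10) as response:
        return json.load(response)


def ensure_fresh(tokens, client_id, client_secret,
                 send=send_request, now=time.time, margin=60):
    """Hypothetical helper: return tokens, refreshing them when close to expiry."""
    # Assumption: refresh `margin` seconds early to absorb clock drift and latency.
    if now() < tokens["expires_at"] - margin:
        return tokens
    reply = send(
        build_refresh_request(client_id, client_secret, tokens["refresh_token"])
    )
    # Assumption: the reply uses the RFC 6749 field names, with expires_in in seconds.
    return {
        "access_token": reply["access_token"],
        # Use the new refresh token if one is issued, otherwise keep the old one.
        "refresh_token": reply.get("refresh_token", tokens["refresh_token"]),
        "expires_at": now() + reply["expires_in"],
    }
```

Call `ensure_fresh` before each API request and persist the returned dict immediately. RFC 6749 lets the server issue a new refresh token and revoke the old one, so losing the new value may force the user to authorize again. The `send` and `now` parameters are injectable so the logic can be tested without network access.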
