# User OAuth Basic

See [../concepts/oauth-flows.md](../concepts/oauth-flows.md) and the official Zoom samples for implementation details.

Official sample repositories:
- https://github.com/zoom/oauth-sample-app
- https://github.com/zoom/server-to-server-oauth-token
- https://github.com/zoom/server-to-server-oauth-starter-api
- https://github.com/zoom/user-level-oauth-starter
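
As a quick orientation before reading those samples, here is a minimal sketch of user-level OAuth, assuming the standard OAuth 2.0 authorization code grant with a client secret. It is not taken from the repositories above. The two endpoint URLs are assumptions to verify against Zoom's current documentation, and the helper names (`build_authorize_url`, `extract_code`, `build_token_request`) are hypothetical.

```python
import base64
import hmac
import secrets
from urllib.parse import parse_qs, urlencode, urlparse
from urllib.request import Request

# Assumption: endpoint URLs; verify against Zoom's current OAuth docs.
AUTHORIZE_URL = "https://zoom.us/oauth/authorize"
TOKEN_URL = "https://zoom.us/oauth/token"


def build_authorize_url(client_id, redirect_uri):
    """Hypothetical helper: return (consent URL, state to store in the session)."""
    state = secrets.token_urlsafe(32)  # Unguessable value for CSRF protection.
    query = urlencode({
        "response_type": "code",
        "client_id": client_id,
        "redirect_uri": redirect_uri,
        "state": state,
    })
    return f"{AUTHORIZE_URL}?{query}", state


def extract_code(callback_url, expected_state):
    """Hypothetical helper: check state, then return the authorization code."""
    params = parse_qs(urlparse(callback_url).query)
    received = params.get("state", [""])[0]
    # Reject an empty stored state, and compare in constant time otherwise.
    if not expected_state or not hmac.compare_digest(
        received.encode(), expected_state.encode()
    ):
        raise ValueError("state mismatch")
    if "code" not in params:
        raise ValueError("callback has no authorization code")
    return params["code"][0]


def build_token_request(client_id, client_secret, code, redirect_uri):
    """Hypothetical helper: build (but do not send) the code-for-token POST."""
    # Assumption: client credentials are sent via HTTP Basic authentication.
    credentials = base64.b64encode(f"{client_id}:{client_secret}".encode()).decode()
    body = urlencode({
        "grant_type": "authorization_code",
        "code": code,
        "redirect_uri": redirect_uri,  # Must match the authorize request.
    }).encode()
    headers = {
        "Authorization": f"Basic {credentials}",
        "Content-Type": "application/x-www-form-urlencoded",
    }
    return Request(TOKEN_URL, data=body, headers=headers, method="POST")
```

A server would redirect the user to the consent URL, call `extract_code` in its redirect handler, and send the token request with `urllib.request.urlopen`. The exchange belongs on the server so the client secret never reaches the browser. Token storage and refresh are left out of this sketch.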
