# User OAuth with MySQL

See [../concepts/oauth-flows.md](../concepts/oauth-flows.md) and the official Zoom samples for implementation details.

Official sample repositories:
- https://github.com/zoom/oauth-sample-app
- https://github.com/zoom/server-to-server-oauth-token
- https://github.com/zoom/server-to-server-oauth-starter-api
- https://github.com/zoom/user-level-oauth-starter
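
A minimal sketch of how user-level OAuth tokens could be requested and kept in MySQL, not code from the samples above. The token URL, request parameters, and response fields (`access_token`, `refresh_token`, `expires_in`) are assumptions based on standard OAuth 2.0, so confirm them against the official samples. The `zoom_tokens` table and all helper names are hypothetical, and the cursor is assumed to come from a MySQL driver that uses `%s` placeholders.

```python
import base64
import time
import urllib.parse
import urllib.request

# Assumption: token endpoint; verify against the official Zoom samples.
TOKEN_URL = "https://zoom.us/oauth/token"

# Hypothetical table: one row per user, expiry stored as Unix seconds.
SCHEMA = """
CREATE TABLE IF NOT EXISTS zoom_tokens (
  user_id       VARCHAR(64) PRIMARY KEY,
  access_token  TEXT NOT NULL,
  refresh_token TEXT NOT NULL,
  expires_at    BIGINT NOT NULL
)
"""

# REPLACE swaps out any existing row that has the same primary key.
SAVE_SQL = """
REPLACE INTO zoom_tokens (user_id, access_token, refresh_token, expires_at)
VALUES (%s, %s, %s, %s)
"""


def build_token_request(client_id, client_secret, params):
    """Hypothetical helper: build (but do not send) a form-encoded POST."""
    # Assumption: the client authenticates with HTTP Basic credentials.
    creds = base64.b64encode(f"{client_id}:{client_secret}".encode()).decode()
    return urllib.request.Request(
        TOKEN_URL,
        data=urllib.parse.urlencode(params).encode(),
        headers={
            "Authorization": f"Basic {creds}",
            "Content-Type": "application/x-www-form-urlencoded",
        },
        method="POST",
    )


def code_params(code, redirect_uri):
    """Hypothetical helper: parameters for the initial code exchange."""
    return {
        "grant_type": "authorization_code",
        "code": code,
        "redirect_uri": redirect_uri,
    }


def refresh_params(refresh_token):
    """Hypothetical helper: parameters for renewing an access token."""
    return {"grant_type": "refresh_token", "refresh_token": refresh_token}


def save_tokens(cursor, user_id, tokens, now=None):
    """Hypothetical helper: store a token response; the caller commits."""
    now = int(time.time()) if now is None else now
    # Convert the relative lifetime into an absolute timestamp.
    expires_at = now + int(tokens["expires_in"])
    cursor.execute(
        SAVE_SQL,
        (user_id, tokens["access_token"], tokens["refresh_token"], expires_at),
    )
    return expires_at


def needs_refresh(expires_at, now=None, skew=60):
    """Hypothetical helper: True once within `skew` seconds of expiry."""
    now = int(time.time()) if now is None else now
    return now >= expires_at - skew
```

The sketch overwrites both tokens on every save, so a refresh response that carries a new refresh token replaces the old one. It stores tokens in plain text for brevity; a real deployment should encrypt them at rest.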
