# Classic OAuth Scopes

> Source: https://developers.zoom.us/docs/integrations/oauth-scopes/
>
> API links on this page are relative to https://developers.zoom.us.

## Account

### account:master

View and manage sub accounts

**Associated APIs:**

- [Update the account owner](/docs/api/rest/reference/account/ma/#operation/UpdateTheAccountOwner)
- [Get sub account details](/docs/api/rest/reference/account/ma/#operation/GetSubAccountDetails)
- [Get account's managed domains](/docs/api/rest/reference/account/ma/#operation/accountManagedDomain)
- [List upcoming renewal accounts](/docs/api/rest/reference/billing/ma/#operation/Getupcomingrenewalaccounts)
- [Delete virtual background files](/docs/api/rest/reference/account/ma/#operation/delVB)
- [Create a sub account](/docs/api/rest/reference/account/ma/#operation/accountCreate)
- [Update options](/docs/api/rest/reference/account/ma/#operation/UpdateOptions)
- [Get plan usage](/docs/api/rest/reference/billing/ma/#operation/GetPlanUsage)
- [Get account's trusted domains](/docs/api/rest/reference/account/ma/#operation/accountTrustedDomain)
- [List sub accounts](/docs/api/rest/reference/account/ma/#operation/accounts)
- [Disassociate a sub account](/docs/api/rest/reference/account/ma/#operation/DisassociateASubAccount)
- [Upload virtual background files](/docs/api/rest/reference/account/ma/#operation/uploadVB)
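
As an illustration, here is a minimal sketch of preparing the "List sub accounts" call with a token that carries `account:master`. The base URL, the `/accounts` path, and the `page_size` parameter are assumptions to confirm against the linked API reference, and the function name is hypothetical.

```python
import urllib.parse
import urllib.request

# Assumption: base URL is not stated on this page; confirm it in the API reference.
API_BASE = "https://api.zoom.us/v2"


def build_list_sub_accounts_request(
    access_token: str, page_size: int = 30
) -> urllib.request.Request:
    """Hypothetical helper: build (but do not send) the request."""
    # Assumption: the endpoint is GET /accounts and accepts page_size.
    query = urllib.parse.urlencode({"page_size": page_size})
    return urllib.request.Request(
        f"{API_BASE}/accounts?{query}",
        headers={"Authorization": f"Bearer {access_token}"},
        method="GET",
    )
```

Passing the returned object to `urllib.request.urlopen` would send it.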

### account:read:admin

View account info

**Associated APIs:**

- [Get locked settings](/docs/api/rest/reference/account/methods/#operation/getAccountLockSettings)
- [Get indicators settings](/docs/api/rest/reference/iq/methods/#operation/accountIndicatorsSettings)
- [Get an account's webinar registration settings](/docs/api/rest/reference/account/ma/#operation/accountSettingsRegistration)
- [Get account settings](/docs/api/rest/reference/account/ma/#operation/accountSettings)
- [Get account's managed domains](/docs/api/rest/reference/account/methods/#operation/accountManagedDomain)
- [Get account's trusted domains](/docs/api/rest/reference/account/methods/#operation/accountTrustedDomain)
- [Get indicators settings [Deprecated]](/docs/api/rest/reference/iq/methods/#operation/accountSettingsIndicatorsDeprecated)

### account:write:admin

View and manage account info

**Associated APIs:**

- [Update locked settings](/docs/api/rest/reference/account/methods/#operation/UpdateLockedSettings)
- [Get locked settings](/docs/api/rest/reference/account/ma/#operation/getAccountLockSettings)
- [Get indicators settings](/docs/api/rest/reference/iq/methods/#operation/accountIndicatorsSettings)
- [Update the account owner](/docs/api/rest/reference/account/methods/#operation/UpdateTheAccountOwner)
- [Upload virtual background files](/docs/api/rest/reference/account/ma/#operation/uploadVB)
- [Update account settings](/docs/api/rest/reference/account/methods/#operation/accountSettingsUpdate)
- [Get indicators settings [Deprecated]](/docs/api/rest/reference/iq/methods/#operation/accountSettingsIndicatorsDeprecated)
- [Get an account's webinar registration settings](/docs/api/rest/reference/account/ma/#operation/accountSettingsRegistration)
- [Delete virtual background files](/docs/api/rest/reference/account/ma/#operation/delVB)
- [Update an account's webinar registration settings](/docs/api/rest/reference/account/ma/#operation/accountSettingsRegistrationUpdate)
- [Get account settings](/docs/api/rest/reference/account/ma/#operation/accountSettings)
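
Several account operations are listed under more than one scope. The sketch that follows checks a token's granted scopes before making a call. It assumes the granted scopes arrive as a space-delimited string (the OAuth 2.0 convention) and that any one listed scope is sufficient; the table and function names are hypothetical.

```python
# Hypothetical lookup table, excerpted from the account scope lists.
SCOPES_FOR_OPERATION = {
    "Get account settings": {"account:read:admin", "account:write:admin"},
    "Update account settings": {"account:write:admin"},
    "Upload virtual background files": {"account:master", "account:write:admin"},
}


def can_call(operation: str, granted: str) -> bool:
    """Return True if any granted scope is listed for the operation."""
    # Assumption: `granted` is a space-delimited scope string.
    granted_scopes = set(granted.split())
    # Assumption: holding any one of the listed scopes is enough.
    return bool(SCOPES_FOR_OPERATION[operation] & granted_scopes)
```

Under these assumptions, a token with only `account:read:admin` can get account settings but cannot update them.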

## Billing

### billing:master

View and manage sub accounts' billing info

**Associated APIs:**

- [Subscribe an account to a plan](/docs/api/rest/reference/billing/ma/#operation/SubscribeAccountToAPlan)
- [Get invoice details](/docs/api/rest/reference/billing/ma/#operation/GetInvoiceDetails)
- [Cancel additional plans](/docs/api/rest/reference/billing/ma/#operation/CancelAdditionalPlans)
- [Get account plan information](/docs/api/rest/reference/billing/ma/#operation/GetAccountPlanInformation)
- [Generate sub accounts' billing invoice reports](/docs/api/rest/reference/billing/ma/#operation/generateSubInvoiceReport)
- [Get billing information](/docs/api/rest/reference/billing/ma/#operation/GetBillingInformation)
- [Delete subaccounts' billing invoice report](/docs/api/rest/reference/billing/ma/#operation/deleteBillingInvoiceReport)
- [Subscribe subaccount to an additional plan](/docs/api/rest/reference/billing/ma/#operation/SubscribeAccountToAnAdditionalPlan)
- [Update an account's additional plan](/docs/api/rest/reference/billing/ma/#operation/UpdateAnAccount'sAdditionalPlan)
- [Download an invoice file](/docs/api/rest/reference/billing/ma/#operation/downloadInvoicePDF)
- [Update a base plan](/docs/api/rest/reference/billing/ma/#operation/UpdateABasePlan)
- [List upcoming renewal accounts](/docs/api/rest/reference/billing/ma/#operation/Getupcomingrenewalaccounts)
- [List billing invoices](/docs/api/rest/reference/billing/ma/#operation/ListBillingInvoices)
- [List sub accounts' billing invoice reports](/docs/api/rest/reference/billing/ma/#operation/listSubInvoiceReport)
- [Download subaccounts' billing invoice reports](/docs/api/rest/reference/billing/ma/#operation/downloadBillingInvoiceReport)
- [Download an invoice file (v2)](/docs/api/rest/reference/billing/ma/#operation/downloadInvoicePDFFile)
- [Cancel a base plan](/docs/api/rest/reference/billing/ma/#operation/CancelABasePlan)
- [Update billing information](/docs/api/rest/reference/billing/ma/#operation/UpdateBillingInformation)
- [Get plan usage](/docs/api/rest/reference/billing/ma/#operation/GetPlanUsage)
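
A minimal sketch of preparing the "Get billing information" call for one sub account with a `billing:master` token. The base URL and the `/accounts/{accountId}/billing` path are assumptions to verify in the linked reference; the function name is hypothetical.

```python
import urllib.parse
import urllib.request

# Assumption: base URL is not stated on this page.
API_BASE = "https://api.zoom.us/v2"


def build_get_billing_request(
    access_token: str, account_id: str
) -> urllib.request.Request:
    """Hypothetical helper: build (but do not send) the request."""
    # Percent-encode the ID so it stays a single path segment.
    segment = urllib.parse.quote(account_id, safe="")
    # Assumption: the endpoint is GET /accounts/{accountId}/billing.
    return urllib.request.Request(
        f"{API_BASE}/accounts/{segment}/billing",
        headers={"Authorization": f"Bearer {access_token}"},
        method="GET",
    )
```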

## Calendar

### calendar:read

View calendar

**Associated APIs:**

- [Get the specified user calendar settings of the authenticated user](/docs/api/rest/reference/zoom-calendar/methods/#operation/Getsetting)
- [Get the color definitions for calendars and events](/docs/api/rest/reference/zoom-calendar/methods/#operation/Getcolor)
- [Query freebusy information for a set of calendars](/docs/api/rest/reference/zoom-calendar/methods/#operation/Queryfreebusy)
- [List ACL rules of specified calendar](/docs/api/rest/reference/zoom-calendar/methods/#operation/Listacl)
- [List all user calendar settings of the authenticated user](/docs/api/rest/reference/zoom-calendar/methods/#operation/Listsettings)
- [Get a specified calendar from the user's own calendarList](/docs/api/rest/reference/zoom-calendar/methods/#operation/GetcalendarList)
- [Get the specified event on the specified calendar](/docs/api/rest/reference/zoom-calendar/methods/#operation/Getevent)
- [List events on the specified calendar](/docs/api/rest/reference/zoom-calendar/methods/#operation/Listevent)
- [List the calendars in the user's own calendarList](/docs/api/rest/reference/zoom-calendar/methods/#operation/ListcalendarList)
- [Get the specified calendar](/docs/api/rest/reference/zoom-calendar/methods/#operation/Getcalendar)
- [List all instances of the specified recurring event](/docs/api/rest/reference/zoom-calendar/methods/#operation/Instanceevent)
- [Get the specified ACL rule](/docs/api/rest/reference/zoom-calendar/methods/#operation/Getacl)

### calendar:read:admin

View calendar

**Associated APIs:**

- [Get the specified calendar](/docs/api/rest/reference/zoom-calendar/methods/#operation/Getcalendar)
- [Get the specified event on the specified calendar](/docs/api/rest/reference/zoom-calendar/methods/#operation/Getevent)
- [Query freebusy information for a set of calendars](/docs/api/rest/reference/zoom-calendar/methods/#operation/Queryfreebusy)
- [List ACL rules of specified calendar](/docs/api/rest/reference/zoom-calendar/methods/#operation/Listacl)
- [Get the specified user calendar settings of the authenticated user](/docs/api/rest/reference/zoom-calendar/methods/#operation/Getsetting)
- [List all user calendar settings of the authenticated user](/docs/api/rest/reference/zoom-calendar/methods/#operation/Listsettings)
- [List all instances of the specified recurring event](/docs/api/rest/reference/zoom-calendar/methods/#operation/Instanceevent)
- [Get the color definitions for calendars and events](/docs/api/rest/reference/zoom-calendar/methods/#operation/Getcolor)
- [Get the specified ACL rule](/docs/api/rest/reference/zoom-calendar/methods/#operation/Getacl)
- [List events on the specified calendar](/docs/api/rest/reference/zoom-calendar/methods/#operation/Listevent)
- [Get a specified calendar from the user's own calendarList](/docs/api/rest/reference/zoom-calendar/methods/#operation/GetcalendarList)
- [List the calendars in the user's own calendarList](/docs/api/rest/reference/zoom-calendar/methods/#operation/ListcalendarList)

### calendar:write

Manage calendar

**Associated APIs:**

- [Insert an existing calendar to the user's own calendarList](/docs/api/rest/reference/zoom-calendar/methods/#operation/InsertcalendarList)
- [Insert a new event to the specified calendar](/docs/api/rest/reference/zoom-calendar/methods/#operation/Insertevent)
- [Quick add an event to the specified calendar](/docs/api/rest/reference/zoom-calendar/methods/#operation/Quickaddevent)
- [Delete a calendar owned by a user](/docs/api/rest/reference/zoom-calendar/methods/#operation/Deletecalendar)
- [Move the specified event from a calendar to another specified calendar](/docs/api/rest/reference/zoom-calendar/methods/#operation/Moveevent)
- [Update the specified calendar](/docs/api/rest/reference/zoom-calendar/methods/#operation/Patchcalendar)
- [Import event to the specified calendar](/docs/api/rest/reference/zoom-calendar/methods/#operation/Importevent)
- [Create a new secondary calendar](/docs/api/rest/reference/zoom-calendar/methods/#operation/Insertcalendar)
- [Create a new ACL rule](/docs/api/rest/reference/zoom-calendar/methods/#operation/Insertacl)
- [Delete an existing ACL rule](/docs/api/rest/reference/zoom-calendar/methods/#operation/Deleteacl)
- [Delete an existing calendar from the user's own calendarList](/docs/api/rest/reference/zoom-calendar/methods/#operation/DeletecalendarList)
- [Update the specified event on the specified calendar](/docs/api/rest/reference/zoom-calendar/methods/#operation/Patchevent)
- [Update the specified ACL rule](/docs/api/rest/reference/zoom-calendar/methods/#operation/Patchacl)
- [Update an existing calendar in the user's own calendarList](/docs/api/rest/reference/zoom-calendar/methods/#operation/PatchcalendarList)
- [Patch the specified user calendar settings of the authenticated user](/docs/api/rest/reference/zoom-calendar/methods/#operation/Patchsetting)
- [Delete an existing event from the specified calendar](/docs/api/rest/reference/zoom-calendar/methods/#operation/Deleteevent)

### calendar:write:admin

Manage calendar

**Associated APIs:**

- [Delete an existing ACL rule](/docs/api/rest/reference/zoom-calendar/methods/#operation/Deleteacl)
- [Create a new ACL rule](/docs/api/rest/reference/zoom-calendar/methods/#operation/Insertacl)
- [Delete an existing event from the specified calendar](/docs/api/rest/reference/zoom-calendar/methods/#operation/Deleteevent)
- [Quick add an event to the specified calendar](/docs/api/rest/reference/zoom-calendar/methods/#operation/Quickaddevent)
- [Delete an existing calendar from the user's own calendarList](/docs/api/rest/reference/zoom-calendar/methods/#operation/DeletecalendarList)
- [Update the specified event on the specified calendar](/docs/api/rest/reference/zoom-calendar/methods/#operation/Patchevent)
- [Insert an existing calendar to the user's own calendarList](/docs/api/rest/reference/zoom-calendar/methods/#operation/InsertcalendarList)
- [Insert a new event to the specified calendar](/docs/api/rest/reference/zoom-calendar/methods/#operation/Insertevent)
- [Create a new secondary calendar](/docs/api/rest/reference/zoom-calendar/methods/#operation/Insertcalendar)
- [Update an existing calendar in the user's own calendarList](/docs/api/rest/reference/zoom-calendar/methods/#operation/PatchcalendarList)
- [Patch the specified user calendar settings of the authenticated user](/docs/api/rest/reference/zoom-calendar/methods/#operation/Patchsetting)
- [Import event to the specified calendar](/docs/api/rest/reference/zoom-calendar/methods/#operation/Importevent)
- [Update the specified ACL rule](/docs/api/rest/reference/zoom-calendar/methods/#operation/Patchacl)
- [Update the specified calendar](/docs/api/rest/reference/zoom-calendar/methods/#operation/Patchcalendar)
- [Delete a calendar owned by a user](/docs/api/rest/reference/zoom-calendar/methods/#operation/Deletecalendar)
- [Move the specified event from a calendar to another specified calendar](/docs/api/rest/reference/zoom-calendar/methods/#operation/Moveevent)
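
The calendar write scopes list no get, list, or query operations, so an app that both reads and modifies calendars likely needs a read scope and a write scope. A small sketch of picking those scopes, assuming the lists above are complete and the `:admin` variants are the ones an account-level app uses; the function and parameter names are hypothetical.

```python
def calendar_scopes(read: bool, write: bool, admin: bool = False) -> list[str]:
    """Hypothetical helper: return the calendar scopes to request."""
    # Assumption: account-level apps use the :admin variants.
    suffix = ":admin" if admin else ""
    scopes = []
    if read:
        scopes.append(f"calendar:read{suffix}")
    if write:
        # Assumption: write does not imply read, matching the listed operations.
        scopes.append(f"calendar:write{suffix}")
    return scopes
```

For example, `calendar_scopes(read=True, write=True)` returns `["calendar:read", "calendar:write"]`.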

## Chat

### chat:read

View chat message info

**Associated APIs:**

- [List shared space members](/docs/api/rest/reference/chat/methods/#operation/listSharedSpaceMembers)
- [List shared spaces](/docs/api/rest/reference/chat/methods/#operation/listSharedSpaces)
- [List custom emojis](/docs/api/rest/reference/chat/methods/#operation/listCustomEmojis)
- [Get file info](/docs/api/rest/reference/chat/methods/#operation/getFileInfo)
- [List pinned history messages of channel](/docs/api/rest/reference/chat/methods/#operation/listChannelPinnedMessages)
- [Get a shared space](/docs/api/rest/reference/chat/methods/#operation/getASharedSpace)
- [List shared space channels](/docs/api/rest/reference/chat/methods/#operation/listSharedSpaceChannels)

### chat:read:admin

View chat message info

**Associated APIs:**

- [List custom emojis](/docs/api/rest/reference/chat/methods/#operation/listCustomEmojis)
- [List shared space channels](/docs/api/rest/reference/chat/methods/#operation/listSharedSpaceChannels)
- [Get a shared space](/docs/api/rest/reference/chat/methods/#operation/getASharedSpace)
- [List shared space members](/docs/api/rest/reference/chat/methods/#operation/listSharedSpaceMembers)
- [List pinned history messages of channel](/docs/api/rest/reference/chat/methods/#operation/listChannelPinnedMessages)
- [List shared spaces](/docs/api/rest/reference/chat/methods/#operation/listSharedSpaces)

### chat:write

Manage chat message info

**Associated APIs:**

- [Delete a shared space](/docs/api/rest/reference/chat/methods/#operation/deleteSpace)
- [Create a shared space](/docs/api/rest/reference/chat/methods/#operation/createSpace)
- [List shared space members](/docs/api/rest/reference/chat/methods/#operation/listSharedSpaceMembers)
- [Add a custom emoji](/docs/api/rest/reference/chat/methods/#operation/addACustomEmoji)
- [Demote shared space administrators to members](/docs/api/rest/reference/chat/methods/#operation/demoteSpaceAdmins)
- [List custom emojis](/docs/api/rest/reference/chat/methods/#operation/listCustomEmojis)
- [Promote shared space members to administrators](/docs/api/rest/reference/chat/methods/#operation/promoteSpaceMembers)
- [Remove members from a shared space](/docs/api/rest/reference/chat/methods/#operation/deleteSpaceMembers)
- [Delete a chat file](/docs/api/rest/reference/chat/methods/#operation/deleteChatFile)
- [Update shared space settings](/docs/api/rest/reference/chat/methods/#operation/updateSharedSpaceSettings)
- [Transfer shared space ownership](/docs/api/rest/reference/chat/methods/#operation/transferSpaceOwner)
- [Move shared space channels](/docs/api/rest/reference/chat/methods/#operation/updateSharedSpaceChannels)
- [List pinned history messages of channel](/docs/api/rest/reference/chat/methods/#operation/listChannelPinnedMessages)
- [Delete a custom emoji](/docs/api/rest/reference/chat/methods/#operation/DeleteCustomEmoji)
- [Get a shared space](/docs/api/rest/reference/chat/methods/#operation/getASharedSpace)
- [List shared space channels](/docs/api/rest/reference/chat/methods/#operation/listSharedSpaceChannels)
- [Perform operations on the message of channel](/docs/api/rest/reference/chat/methods/#operation/PerformMessageOfChannel)
- [Add members to a shared space](/docs/api/rest/reference/chat/methods/#operation/addSpaceMembers)
- [List shared spaces](/docs/api/rest/reference/chat/methods/#operation/listSharedSpaces)

### chat:write:admin

Manage chat message info

**Associated APIs:**

- [List custom emojis](/docs/api/rest/reference/chat/methods/#operation/listCustomEmojis)
- [Create a shared space](/docs/api/rest/reference/chat/methods/#operation/createSpace)
- [Demote shared space administrators to members](/docs/api/rest/reference/chat/methods/#operation/demoteSpaceAdmins)
- [Add a custom emoji](/docs/api/rest/reference/chat/methods/#operation/addACustomEmoji)
- [List shared spaces](/docs/api/rest/reference/chat/methods/#operation/listSharedSpaces)
- [Promote shared space members to administrators](/docs/api/rest/reference/chat/methods/#operation/promoteSpaceMembers)
- [Update shared space settings](/docs/api/rest/reference/chat/methods/#operation/updateSharedSpaceSettings)
- [Remove members from a shared space](/docs/api/rest/reference/chat/methods/#operation/deleteSpaceMembers)
- [Delete a custom emoji](/docs/api/rest/reference/chat/methods/#operation/DeleteCustomEmoji)
- [Add members to a shared space](/docs/api/rest/reference/chat/methods/#operation/addSpaceMembers)
- [Get a shared space](/docs/api/rest/reference/chat/methods/#operation/getASharedSpace)
- [List shared space channels](/docs/api/rest/reference/chat/methods/#operation/listSharedSpaceChannels)
- [Delete a shared space](/docs/api/rest/reference/chat/methods/#operation/deleteSpace)
- [List shared space members](/docs/api/rest/reference/chat/methods/#operation/listSharedSpaceMembers)
- [Transfer shared space ownership](/docs/api/rest/reference/chat/methods/#operation/transferSpaceOwner)
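
The four `chat:*` scopes overlap only partly: for example, "Get file info" appears under `chat:read` alone, and "Delete a chat file" under `chat:write` alone. This sketch finds the fewest scopes that cover a set of operations by brute-force search. It assumes the lists above are complete for the excerpted operations; the table and function names are hypothetical.

```python
from itertools import combinations

# Hypothetical table: operation IDs excerpted from the chat scope lists.
CHAT_SCOPES = {
    "chat:read": {"listSharedSpaces", "listChannelPinnedMessages", "getFileInfo"},
    "chat:read:admin": {"listSharedSpaces", "listChannelPinnedMessages"},
    "chat:write": {
        "listSharedSpaces",
        "listChannelPinnedMessages",
        "createSpace",
        "deleteChatFile",
    },
    "chat:write:admin": {"listSharedSpaces", "createSpace"},
}


def fewest_scopes(needed: set[str]) -> tuple[str, ...]:
    """Return the first smallest scope combination covering every operation."""
    # Try one scope, then pairs, and so on; ties follow the table's order.
    for size in range(1, len(CHAT_SCOPES) + 1):
        for combo in combinations(CHAT_SCOPES, size):
            covered = set().union(*(CHAT_SCOPES[scope] for scope in combo))
            if needed <= covered:
                return combo
    raise ValueError("no combination of listed scopes covers these operations")
```

The search minimizes the number of scopes, which is not always the same as granting the least privilege.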

### chat_channel:read

View the current user's team chat channels

**Associated APIs:**

- [Get a channel](/docs/api/rest/reference/chat/methods/#operation/getUserLevelChannel)
- [List channel members](/docs/api/rest/reference/chat/methods/#operation/listChannelMembers)
- [List channel administrators](/docs/api/rest/reference/chat/methods/#operation/listChannelAdministrators)
- [List the members of a mention group](/docs/api/rest/reference/chat/methods/#operation/listTheMembersOfMentionGroup)
- [Search user's or account's channels](/docs/api/rest/reference/chat/methods/#operation/searchChannels)
- [List channel mention groups](/docs/api/rest/reference/chat/methods/#operation/getChannelMentionGroup)
- [List user's channels](/docs/api/rest/reference/chat/methods/#operation/getChannels)
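
A minimal sketch of reading every page of "List user's channels" with a `chat_channel:read` token. The `page_size` and `next_page_token` parameters and the `channels` response field are assumptions to check in the linked reference; `fetch_page` is a hypothetical callable that performs the authenticated request and returns the decoded JSON.

```python
from typing import Callable, Iterator


def iter_channels(
    fetch_page: Callable[[dict], dict], page_size: int = 50
) -> Iterator[dict]:
    """Hypothetical helper: yield channels across all result pages."""
    token = ""
    while True:
        # Assumption: the endpoint accepts page_size and next_page_token.
        params = {"page_size": page_size}
        if token:
            params["next_page_token"] = token
        page = fetch_page(params)
        # Assumption: results are returned under the "channels" key.
        yield from page.get("channels", [])
        token = page.get("next_page_token", "")
        if not token:  # An empty or missing token marks the last page.
            return
```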

### chat_channel:read:admin

View all users' team chat channels

**Associated APIs:**

- [List channel activity logs](/docs/api/rest/reference/chat/methods/#operation/listChannelActivityLogs)
- [List user's channels](/docs/api/rest/reference/chat/methods/#operation/getChannels)
- [List channel members (Groups)](/docs/api/rest/reference/chat/methods/#operation/listChannelMembersGroups)
- [Get a channel](/docs/api/rest/reference/chat/methods/#operation/getUserLevelChannel)
- [List channel mention groups](/docs/api/rest/reference/chat/methods/#operation/getChannelMentionGroup)
- [List channel members](/docs/api/rest/reference/chat/methods/#operation/listChannelMembers)
- [List channel administrators](/docs/api/rest/reference/chat/methods/#operation/listChannelAdministrators)
- [List account's public channels](/docs/api/rest/reference/chat/methods/#operation/getAccountChannels)
- [Search user's or account's channels](/docs/api/rest/reference/chat/methods/#operation/searchChannels)
- [Get retention policy of a channel](/docs/api/rest/reference/chat/methods/#operation/getChannelRetention)

### chat_channel:read:member

View team chat channels as a member

**Associated APIs:**

- [List the members of a mention group](/docs/api/rest/reference/chat/methods/#operation/listTheMembersOfMentionGroup)

### chat_channel:write

View and manage the current user's team chat channels

**Associated APIs:**

- [List user's channels](/docs/api/rest/reference/chat/methods/#operation/getChannels)
- [Batch demote channel administrators](/docs/api/rest/reference/chat/methods/#operation/batchDemoteChannelAdministrators)
- [Leave a channel](/docs/api/rest/reference/chat/methods/#operation/leaveChannel)
- [Perform operations on channels](/docs/api/rest/reference/chat/methods/#operation/PerformOperationsOnChannels)
- [Join a channel](/docs/api/rest/reference/chat/methods/#operation/joinChannel)
- [Search user's or account's channels](/docs/api/rest/reference/chat/methods/#operation/searchChannels)
- [Add channel members to a mention group](/docs/api/rest/reference/chat/methods/#operation/addAChannelMembersToMentionGroup)
- [Update a channel](/docs/api/rest/reference/chat/methods/#operation/updateUserLevelChannel)
- [Delete a channel mention group](/docs/api/rest/reference/chat/methods/#operation/deleteAChannelMentionGroup)
- [List channel members](/docs/api/rest/reference/chat/methods/#operation/listChannelMembers)
- [Invite channel members](/docs/api/rest/reference/chat/methods/#operation/InviteUserLevelChannelMembers)
- [Batch delete channels](/docs/api/rest/reference/chat/methods/#operation/batchDeleteChannelsAccountLevel)
- [Update a channel mention group's information](/docs/api/rest/reference/chat/methods/#operation/updateChannelMentionGroup)
- [Create a channel mention group](/docs/api/rest/reference/chat/methods/#operation/createChannelMentionGroup)
- [Promote channel members to administrators](/docs/api/rest/reference/chat/methods/#operation/promoteChannelMembersAsAdmin)
- [Batch remove members from a user's channel](/docs/api/rest/reference/chat/methods/#operation/batchRemoveUserChannelMembers)
- [Get a channel](/docs/api/rest/reference/chat/methods/#operation/getUserLevelChannel)
- [Delete a channel](/docs/api/rest/reference/chat/methods/#operation/deleteChannel)
- [Batch remove members from a channel](/docs/api/rest/reference/chat/methods/#operation/batchRemoveChannelMembers)
- [Remove a member](/docs/api/rest/reference/chat/methods/#operation/removeAUserLevelChannelMember)
- [Create a channel](/docs/api/rest/reference/chat/methods/#operation/createChannel)
- [Remove channel mention group members](/docs/api/rest/reference/chat/methods/#operation/removeChannelMentionGroupMembers)

### chat_channel:write:admin

View and manage all users' team chat channels

**Associated APIs:**

- [Get a channel](/docs/api/rest/reference/chat/methods/#operation/getChannel)
- [Update a channel](/docs/api/rest/reference/chat/methods/#operation/updateChannel)
- [Batch remove members from a channel](/docs/api/rest/reference/chat/methods/#operation/batchRemoveChannelMembers)
- [Delete a channel](/docs/api/rest/reference/chat/methods/#operation/deleteChannel)
- [List channel members](/docs/api/rest/reference/chat/methods/#operation/listUserLevelChannelMembers)
- [Get retention policy of a channel](/docs/api/rest/reference/chat/methods/#operation/getChannelRetention)
- [Remove a member](/docs/api/rest/reference/chat/methods/#operation/removeAChannelMember)
- [List the members of a mention group](/docs/api/rest/reference/chat/methods/#operation/listTheMembersOfMentionGroup)
- [Update retention policy of a channel](/docs/api/rest/reference/chat/methods/#operation/updateChannelRetention)
- [Create a channel](/docs/api/rest/reference/chat/methods/#operation/createChannel)
- [Join a channel](/docs/api/rest/reference/chat/methods/#operation/joinChannel)
- [Remove channel mention group members](/docs/api/rest/reference/chat/methods/#operation/removeChannelMentionGroupMembers)
- [Search user's or account's channels](/docs/api/rest/reference/chat/methods/#operation/searchChannels)
- [Invite channel members (Groups)](/docs/api/rest/reference/chat/methods/#operation/inviteChannelMembersGroups)
- [Invite channel members](/docs/api/rest/reference/chat/methods/#operation/InviteUserLevelChannelMembers)
- [Batch demote channel administrators](/docs/api/rest/reference/chat/methods/#operation/batchDemoteChannelAdministrators)
- [List channel members (Groups)](/docs/api/rest/reference/chat/methods/#operation/listChannelMembersGroups)
- [Leave a channel](/docs/api/rest/reference/chat/methods/#operation/leaveChannel)
- [Remove a member (group)](/docs/api/rest/reference/chat/methods/#operation/removeAMemberGroup)
- [Perform operations on channels](/docs/api/rest/reference/chat/methods/#operation/PerformOperationsOnChannels)
- [Add channel members to a mention group](/docs/api/rest/reference/chat/methods/#operation/addAChannelMembersToMentionGroup)
- [List user's channels](/docs/api/rest/reference/chat/methods/#operation/getChannels)
- [Delete a channel mention group](/docs/api/rest/reference/chat/methods/#operation/deleteAChannelMentionGroup)
- [List account's public channels](/docs/api/rest/reference/chat/methods/#operation/getAccountChannels)
- [Batch delete channels](/docs/api/rest/reference/chat/methods/#operation/batchDeleteChannelsAccountLevel)
- [Update a channel mention group's information](/docs/api/rest/reference/chat/methods/#operation/updateChannelMentionGroup)
- [Promote channel members to administrators](/docs/api/rest/reference/chat/methods/#operation/promoteChannelMembersAsAdmin)
- [Create a channel mention group](/docs/api/rest/reference/chat/methods/#operation/createChannelMentionGroup)
- [Batch remove members from a user's channel](/docs/api/rest/reference/chat/methods/#operation/batchRemoveUserChannelMembers)
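
"Create a channel" is listed under both `chat_channel:write` and `chat_channel:write:admin`. A minimal sketch of preparing that call follows. The base URL, the path, the `me` value for the current user, and the `name`, `type`, and `members` fields are assumptions to verify in the linked reference; the function name is hypothetical.

```python
import json
import urllib.parse
import urllib.request

# Assumption: base URL is not stated on this page.
API_BASE = "https://api.zoom.us/v2"


def build_create_channel_request(
    access_token: str,
    name: str,
    channel_type: int,
    member_emails: list[str],
    user_id: str = "me",  # Assumption: "me" refers to the token's own user.
) -> urllib.request.Request:
    """Hypothetical helper: build (but do not send) the request."""
    # Assumption: these body fields match the API reference.
    body = {
        "name": name,
        "type": channel_type,
        "members": [{"email": email} for email in member_emails],
    }
    segment = urllib.parse.quote(user_id, safe="")
    # Assumption: the endpoint is POST /chat/users/{userId}/channels.
    return urllib.request.Request(
        f"{API_BASE}/chat/users/{segment}/channels",
        data=json.dumps(body).encode("utf-8"),
        headers={
            "Authorization": f"Bearer {access_token}",
            "Content-Type": "application/json",
        },
        method="POST",
    )
```

With the admin scope, `user_id` would presumably name another user in the account instead of `me`.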

### chat_contact:read

View the current user's team chat contact information

**Associated APIs:**

- [Get user's contact details](/docs/api/rest/reference/chat/methods/#operation/getUserContact)
- [List user's contacts](/docs/api/rest/reference/chat/methods/#operation/getUserContacts)

### chat_contact:write

Send contact invitation

**Associated APIs:**

- [Send new contact invitation](/docs/api/rest/reference/chat/methods/#operation/sendNewContactInvitation)

### chat_contact:write:admin

Send contact invitation

**Associated APIs:**

- [Send new contact invitation](/docs/api/rest/reference/chat/methods/#operation/sendNewContactInvitation)

### chat_event:write

Manage your chat event info

**Associated APIs:**

- [Star or unstar a channel or contact user](/docs/api/rest/reference/chat/methods/#operation/starUnstarChannelContact)

### chat_event:write:admin

Manage the account's chat event info

**Associated APIs:**

- [Star or unstar a channel or contact user](/docs/api/rest/reference/chat/methods/#operation/starUnstarChannelContact)

### chat_history_legal_hold:read:admin

View chat history legal hold info

**Associated APIs:**

- [List legal hold files by given matter](/docs/api/rest/reference/chat/methods/#operation/listLegalHoldFiles)
- [Download legal hold files for given matter](/docs/api/rest/reference/chat/methods/#operation/downloadLegalHoldFiles)
- [List legal hold matters](/docs/api/rest/reference/chat/methods/#operation/listLegalHoldMatters)

### chat_history_legal_hold:write:admin

Manage chat history legal hold info

**Associated APIs:**

- [Update legal hold matter](/docs/api/rest/reference/chat/methods/#operation/updateLegalHoldMatter)
- [List legal hold files by given matter](/docs/api/rest/reference/chat/methods/#operation/listLegalHoldFiles)
- [Download legal hold files for given matter](/docs/api/rest/reference/chat/methods/#operation/downloadLegalHoldFiles)
- [List legal hold matters](/docs/api/rest/reference/chat/methods/#operation/listLegalHoldMatters)
- [Delete legal hold matters](/docs/api/rest/reference/chat/methods/#operation/deleteLegalHoldMatters)
- [Add a legal hold matter](/docs/api/rest/reference/chat/methods/#operation/addLegalHoldMatter)

### chat_message:read

View the current user's team chat messages

**Associated APIs:**

- [Get a forwarded message](/docs/api/rest/reference/chat/methods/#operation/getForwardedMessage)
- [Retrieve a thread](/docs/api/rest/reference/chat/methods/#operation/retrieveThread)
- [Get a message](/docs/api/rest/reference/chat/methods/#operation/getChatMessage)
- [List reminders](/docs/api/rest/reference/chat/methods/#operation/listReminders)
- [List bookmarks](/docs/api/rest/reference/chat/methods/#operation/fetchBookmarks)
- [List a user's chat sessions](/docs/api/rest/reference/chat/methods/#operation/getChatSessions)
- [List scheduled messages](/docs/api/rest/reference/chat/methods/#operation/listScheduledMessages)
- [List user's chat messages](/docs/api/rest/reference/chat/methods/#operation/getChatMessages)

### chat_message:read:admin

View all users' team chat messages

**Associated APIs:**

- [Get a message](/docs/api/rest/reference/chat/methods/#operation/getChatMessage)
- [Retrieve a thread](/docs/api/rest/reference/chat/methods/#operation/retrieveThread)
- [List user's chat messages](/docs/api/rest/reference/chat/methods/#operation/getChatMessages)
- [Get a forwarded message](/docs/api/rest/reference/chat/methods/#operation/getForwardedMessage)
- [List a user's chat sessions](/docs/api/rest/reference/chat/methods/#operation/getChatSessions)

### chat_message:write

View and manage the current user's team chat messages

**Associated APIs:**

- [Mark message read or unread](/docs/api/rest/reference/chat/methods/#operation/markMessage)
- [Create a reminder message](/docs/api/rest/reference/chat/methods/#operation/createReminderForMessage)
- [Send a chat file](/docs/api/rest/reference/chat/methods/#operation/sendChatFile)
- [Send a chat message](/docs/api/rest/reference/chat/methods/#operation/sendaChatMessage)
- [React to a chat message](/docs/api/rest/reference/chat/methods/#operation/reactMessage)
- [Get a message](/docs/api/rest/reference/chat/methods/#operation/getChatMessage)
- [List bookmarks](/docs/api/rest/reference/chat/methods/#operation/fetchBookmarks)
- [Add or remove a bookmark](/docs/api/rest/reference/chat/methods/#operation/addOrRemoveABookmark)
- [Update a message](/docs/api/rest/reference/chat/methods/#operation/editMessage)
- [Delete a reminder for a message](/docs/api/rest/reference/chat/methods/#operation/deleteReminderForMessage)
- [Delete a scheduled message](/docs/api/rest/reference/chat/methods/#operation/deleteScheduleMessage)
- [Delete a message](/docs/api/rest/reference/chat/methods/#operation/deleteChatMessage)
- [Upload a chat file](/docs/api/rest/reference/chat/methods/#operation/uploadAChatFile)
- [List scheduled messages](/docs/api/rest/reference/chat/methods/#operation/listScheduledMessages)
- [List user's chat messages](/docs/api/rest/reference/chat/methods/#operation/getChatMessages)
- [Get a forwarded message](/docs/api/rest/reference/chat/methods/#operation/getForwardedMessage)

### chat_message:write:admin

View and manage all users' team chat messages

**Associated APIs:**

- [Get a forwarded message](/docs/api/rest/reference/chat/methods/#operation/getForwardedMessage)
- [Mark message read or unread](/docs/api/rest/reference/chat/methods/#operation/markMessage)
- [React to a chat message](/docs/api/rest/reference/chat/methods/#operation/reactMessage)
- [Delete a message](/docs/api/rest/reference/chat/methods/#operation/deleteChatMessage)
- [Send a chat message](/docs/api/rest/reference/chat/methods/#operation/sendaChatMessage)
- [Update a message](/docs/api/rest/reference/chat/methods/#operation/editMessage)
- [Get a message](/docs/api/rest/reference/chat/methods/#operation/getChatMessage)
- [Send a chat file](/docs/api/rest/reference/chat/methods/#operation/sendChatFile)
- [List user's chat messages](/docs/api/rest/reference/chat/methods/#operation/getChatMessages)
- [Upload a chat file](/docs/api/rest/reference/chat/methods/#operation/uploadAChatFile)
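
"Send a chat message" is listed under both `chat_message:write` and `chat_message:write:admin`. This is a sketch of preparing the call, assuming the path shown in the code, the `message`, `to_channel`, and `to_contact` fields, and that exactly one recipient is given; confirm these in the linked reference. The function name is hypothetical.

```python
import json
import urllib.parse
import urllib.request
from typing import Optional

# Assumption: base URL is not stated on this page.
API_BASE = "https://api.zoom.us/v2"


def build_send_message_request(
    access_token: str,
    message: str,
    to_channel: Optional[str] = None,
    to_contact: Optional[str] = None,
    user_id: str = "me",  # Assumption: "me" refers to the token's own user.
) -> urllib.request.Request:
    """Hypothetical helper: build (but do not send) the request."""
    # Assumption: exactly one of the two recipient fields is set.
    if (to_channel is None) == (to_contact is None):
        raise ValueError("set exactly one of to_channel or to_contact")
    body = {"message": message}
    if to_channel is not None:
        body["to_channel"] = to_channel
    else:
        body["to_contact"] = to_contact
    segment = urllib.parse.quote(user_id, safe="")
    # Assumption: the endpoint is POST /chat/users/{userId}/messages.
    return urllib.request.Request(
        f"{API_BASE}/chat/users/{segment}/messages",
        data=json.dumps(body).encode("utf-8"),
        headers={
            "Authorization": f"Bearer {access_token}",
            "Content-Type": "application/json",
        },
        method="POST",
    )
```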

### chat_migration:read:admin

View information about a chat history migration

**Associated APIs:**

- [Get migrated Zoom user IDs](/docs/api/rest/reference/chat/methods/#operation/getMigrationUsersMapping)
- [Get migrated Zoom channel IDs](/docs/api/rest/reference/chat/methods/#operation/getMigrationChannelsMapping)

### chat_migration:write:admin

Migrate chat history from another vendor

**Associated APIs:**

- [Migrate channel members](/docs/api/rest/reference/chat/methods/#operation/MigrateChannelMembers)
- [Migrate 1:1 conversation or channel operations](/docs/api/rest/reference/chat/methods/#operation/Migrate1:1ConversationOrChannelOperations)
- [Migrate a chat channel](/docs/api/rest/reference/chat/methods/#operation/MigrateAChatChannel)
- [Migrate chat message reactions](/docs/api/rest/reference/chat/methods/#operation/MigrateChatMessageReactions)
- [Migrate chat messages](/docs/api/rest/reference/chat/methods/#operation/MigrateChatMessages)
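
Sending messages and migrating history sit under different scopes, so an app may want to confirm what it was granted before calling either group of APIs. A minimal sketch, assuming the token response carries a space-separated `scope` string as in standard OAuth 2.0; the `missing_scopes` helper and the sample token are hypothetical.

```python
def missing_scopes(token_response: dict, required: set[str]) -> set[str]:
    """Hypothetical helper: return the required scopes the token was not granted."""
    # Assumption: "scope" is a space-separated string, as in OAuth 2.0.
    granted = set(token_response.get("scope", "").split())
    return required - granted


# Hypothetical token response, trimmed to the one field this check reads.
token = {"scope": "chat_message:write:admin chat_migration:read:admin"}

needed = {"chat_message:write:admin", "chat_migration:write:admin"}
print(missing_scopes(token, needed))  # {'chat_migration:write:admin'}
```

The check matches names exactly and does not treat one scope as implying another.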

### imchat:bot

Enable a Chatbot within the Zoom Team Chat client

**Associated APIs:**

- [Delete a Chatbot message](/docs/api/rest/reference/chatbot/methods/#operation/deleteAChatbotMessage)
- [Send Chatbot messages](/docs/api/rest/reference/chatbot/methods/#operation/sendChatbot)
- [Link Unfurls](/docs/api/rest/reference/chatbot/methods/#operation/unfurlingLink)
- [Edit a Chatbot message](/docs/api/rest/reference/chatbot/methods/#operation/editChatbotMessage)
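
The Chatbot APIs need an access token that carries `imchat:bot`. A minimal sketch of building the token request, assuming chatbot tokens come from the OAuth 2.0 client credentials grant at `https://zoom.us/oauth/token` with HTTP Basic authentication. The grant type and URL are assumptions to verify against the Chatbot docs, and the function name and credentials are hypothetical.

```python
import base64
import urllib.parse
import urllib.request

# Assumption: token endpoint and grant type used for chatbot tokens.
TOKEN_URL = "https://zoom.us/oauth/token"
GRANT_TYPE = "client_credentials"


def build_bot_token_request(client_id: str, client_secret: str) -> urllib.request.Request:
    """Hypothetical helper: build (but do not send) the token request."""
    query = urllib.parse.urlencode({"grant_type": GRANT_TYPE})
    # HTTP Basic auth: base64 of "client_id:client_secret".
    credentials = base64.b64encode(f"{client_id}:{client_secret}".encode()).decode()
    return urllib.request.Request(
        f"{TOKEN_URL}?{query}",
        headers={"Authorization": f"Basic {credentials}"},
        method="POST",
    )


# Placeholder credentials, for illustration only.
request = build_bot_token_request("id", "secret")
print(request.get_method(), request.full_url)
```

Passing the request to `urllib.request.urlopen` would send it; keeping construction separate lets it be inspected without network access.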

### imchat:read:admin

View all users' history and channels

**Associated APIs:**

- [Get chat message reports](/docs/api/rest/reference/chat/methods/#operation/reportChatMessages)
- [Get chat sessions reports](/docs/api/rest/reference/chat/methods/#operation/reportChatSessions)

### imchat:write

Send a team chat message to a Zoom Team Chat user or channel

**Associated APIs:**

- [Send IM messages](/docs/api/rest/reference/chat/methods/#operation/sendimmessages)

## Clips

### clips:read

View your clips information

**Associated APIs:**

- [List clip comments](/docs/api/rest/reference/clips/methods/#operation/Listclipcomments)
- [Get collaborators of a clip](/docs/api/rest/reference/clips/methods/#operation/GetClipCollaborators)
- [Download a clip](/docs/api/rest/reference/clips/methods/#operation/downloadClip)
- [Get a clip](/docs/api/rest/reference/clips/methods/#operation/GetClipById)
- [List all clips](/docs/api/rest/reference/clips/methods/#operation/GetUserClips)

### clips:read:admin

View your clips information

**Associated APIs:**

- [List clip comments](/docs/api/rest/reference/clips/methods/#operation/Listclipcomments)
- [Get collaborators of a clip](/docs/api/rest/reference/clips/methods/#operation/GetClipCollaborators)
- [Download a clip](/docs/api/rest/reference/clips/methods/#operation/downloadClip)
- [Transfer task status check](/docs/api/rest/reference/clips/methods/#operation/Transfertaskstatuscheck)
- [Get a clip](/docs/api/rest/reference/clips/methods/#operation/GetClipById)
- [List all clips](/docs/api/rest/reference/clips/methods/#operation/GetUserClips)

### clips:write

Manage your clips information

**Associated APIs:**

- [Delete a clip (soft delete)](/docs/api/rest/reference/clips/methods/#operation/DeleteClip)
- [Remove the collaborator from a clip](/docs/api/rest/reference/clips/methods/#operation/DeleteCollaborator)
- [Initiate and complete the multipart file upload for a clip](/docs/api/rest/reference/clips/methods/#operation/InitiateAndCompleteAClipMultipartUpload.)
- [Upload clip multipart files](/docs/api/rest/reference/clips/methods/#operation/UploadIqMultipartClipFile)
- [Delete a comment](/docs/api/rest/reference/clips/methods/#operation/Deleteacomment)
- [Upload clip file](/docs/api/rest/reference/clips/methods/#operation/UploadClipFile)

### clips:write:admin

Manage your clips information

**Associated APIs:**

- [Transfer clips owner](/docs/api/rest/reference/clips/methods/#operation/Transferclipsowner)
- [Remove the collaborator from a clip](/docs/api/rest/reference/clips/methods/#operation/DeleteCollaborator)
- [Initiate and complete the multipart file upload for a clip](/docs/api/rest/reference/clips/methods/#operation/InitiateAndCompleteAClipMultipartUpload.)
- [Upload clip file](/docs/api/rest/reference/clips/methods/#operation/UploadClipFile)
- [Delete a clip (soft delete)](/docs/api/rest/reference/clips/methods/#operation/DeleteClip)
- [Delete a comment](/docs/api/rest/reference/clips/methods/#operation/Deleteacomment)
- [Upload clip multipart files](/docs/api/rest/reference/clips/methods/#operation/UploadIqMultipartClipFile)
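
The Clips scopes share descriptions with their `:admin` variants, so the difference shows up only in the API lists. A small sketch that finds the operations listed solely under the `:admin` variant, using the operation IDs from the links above; `CLIPS_SCOPES` and `admin_only` are hypothetical names.

```python
# Hypothetical lookup table: scope -> operation IDs copied from the links above.
CLIPS_SCOPES = {
    "clips:read": {
        "Listclipcomments", "GetClipCollaborators", "downloadClip",
        "GetClipById", "GetUserClips",
    },
    "clips:read:admin": {
        "Listclipcomments", "GetClipCollaborators", "downloadClip",
        "Transfertaskstatuscheck", "GetClipById", "GetUserClips",
    },
    "clips:write": {
        "DeleteClip", "DeleteCollaborator",
        "InitiateAndCompleteAClipMultipartUpload.",
        "UploadIqMultipartClipFile", "Deleteacomment", "UploadClipFile",
    },
    "clips:write:admin": {
        "Transferclipsowner", "DeleteCollaborator",
        "InitiateAndCompleteAClipMultipartUpload.",
        "UploadClipFile", "DeleteClip", "Deleteacomment",
        "UploadIqMultipartClipFile",
    },
}


def admin_only(scope: str) -> set[str]:
    """Hypothetical helper: operations listed under scope:admin but not under scope."""
    return CLIPS_SCOPES[f"{scope}:admin"] - CLIPS_SCOPES[scope]


print(admin_only("clips:read"))   # {'Transfertaskstatuscheck'}
print(admin_only("clips:write"))  # {'Transferclipsowner'}
```

Going by these lists, the ownership transfer operations are the only ones exclusive to the `:admin` scopes. The lists do not say whose clips each scope can reach.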

## Conference Room Connector (CRC)

### apiconnector:master

View and manage sub accounts' API Connector information

**Associated APIs:**

- [List API Connectors](/docs/api/rest/reference/crc/ma/#operation/GetListAPIConnectors)
- [Get an API Connector](/docs/api/rest/reference/crc/ma/#operation/GetAPIConnector)
- [Update an API Connector](/docs/api/rest/reference/crc/ma/#operation/UpdateAPIConnector)
- [Create an API Connector](/docs/api/rest/reference/crc/ma/#operation/CreateAPIConnector)
- [Update an API Connector's private key](/docs/api/rest/reference/crc/ma/#operation/UpdateAPIConnectorPrivateKey)
- [Get an API Connector's private key](/docs/api/rest/reference/crc/ma/#operation/GetanAPIConnector'sprivatekey)
- [Delete an API Connector](/docs/api/rest/reference/crc/ma/#operation/DeleteAPIConnector)

### apiconnector:read:admin

View all API Connector information

**Associated APIs:**

- [Get an API Connector](/docs/api/rest/reference/crc/methods/#operation/GetAPIConnector)
- [List API Connectors](/docs/api/rest/reference/crc/methods/#operation/GetListAPIConnectors)
- [Get an API Connector's private key](/docs/api/rest/reference/crc/methods/#operation/GetanAPIConnector'sprivatekey)

### apiconnector:write:admin

View and manage all API Connector information

**Associated APIs:**

- [Update an API Connector](/docs/api/rest/reference/crc/methods/#operation/UpdateAPIConnector)
- [Delete an API Connector](/docs/api/rest/reference/crc/methods/#operation/DeleteAPIConnector)
- [Update an API Connector's private key](/docs/api/rest/reference/crc/methods/#operation/UpdateAPIConnectorPrivateKey)
- [Create an API Connector](/docs/api/rest/reference/crc/methods/#operation/CreateAPIConnector)

### crc:master

View and manage sub accounts' CRC configuration

**Associated APIs:**

- [Get participant identifier code](/docs/api/rest/reference/crc/methods/#operation/get_participant_identifier_code)

### crc:read:admin

View and manage CRC configuration

**Associated APIs:**

- [Get participant identifier code](/docs/api/rest/reference/crc/methods/#operation/get_participant_identifier_code)

### crc_account:master

View and manage all sub accounts' Cisco/Polycom room account settings

**Associated APIs:**

- [Get Cisco/Polycom Room Account Setting](/docs/api/rest/reference/crc/ma/#operation/getCiscoPolycomRoomAccountSetting)
- [Update Cisco/Polycom Room Account Setting](/docs/api/rest/reference/crc/ma/#operation/UpdateCiscoPolycomRoomAccountSetting)

### crc_account:read:admin

View Cisco/Polycom room account settings

**Associated APIs:**

- [Get Cisco/Polycom Room Account Setting](/docs/api/rest/reference/crc/methods/#operation/getCiscoPolycomRoomAccountSetting)

### crc_account:write:admin

View and manage Cisco/Polycom room account settings

**Associated APIs:**

- [Update Cisco/Polycom Room Account Setting](/docs/api/rest/reference/crc/methods/#operation/UpdateCiscoPolycomRoomAccountSetting)

### crc_rooms:master

View and manage information about sub accounts' managed Cisco and Polycom rooms

**Associated APIs:**

- [Delete a room template](/docs/api/rest/reference/crc/ma/#operation/Deletearoomtemplate)
- [Update a Managed Room](/docs/api/rest/reference/crc/ma/#operation/UpdateaManagedRoom)
- [Update a Room Template](/docs/api/rest/reference/crc/ma/#operation/UpdateaRoomTemplate)
- [Create a Managed Room](/docs/api/rest/reference/crc/ma/#operation/CreateaManagedRoom)
- [Get a Managed Room](/docs/api/rest/reference/crc/ma/#operation/GetaManagedRoom)
- [Get a Room Template](/docs/api/rest/reference/crc/ma/#operation/GetaRoomTemplate)
- [List Room Templates](/docs/api/rest/reference/crc/ma/#operation/ListRoomTemplates)
- [Delete a managed room](/docs/api/rest/reference/crc/ma/#operation/Deleteamanagedroom)
- [List Managed Rooms](/docs/api/rest/reference/crc/ma/#operation/ListManagedRooms)
- [Create a Room Template](/docs/api/rest/reference/crc/ma/#operation/CreateaRoomTemplate)

### crc_rooms:read:admin

View information about all managed Cisco and Polycom rooms

**Associated APIs:**

- [Get a Room Template](/docs/api/rest/reference/crc/methods/#operation/GetaRoomTemplate)
- [List Managed Rooms](/docs/api/rest/reference/crc/methods/#operation/ListManagedRooms)
- [List Room Templates](/docs/api/rest/reference/crc/methods/#operation/ListRoomTemplates)
- [Get a Managed Room](/docs/api/rest/reference/crc/methods/#operation/GetaManagedRoom)

### crc_rooms:write:admin

View and manage information about all managed Cisco and Polycom rooms

**Associated APIs:**

- [Delete a room template](/docs/api/rest/reference/crc/methods/#operation/Deletearoomtemplate)
- [Update a Room Template](/docs/api/rest/reference/crc/methods/#operation/UpdateaRoomTemplate)
- [Create a Room Template](/docs/api/rest/reference/crc/methods/#operation/CreateaRoomTemplate)
- [Create a Managed Room](/docs/api/rest/reference/crc/methods/#operation/CreateaManagedRoom)
- [Delete a managed room](/docs/api/rest/reference/crc/methods/#operation/Deleteamanagedroom)
- [Update a Managed Room](/docs/api/rest/reference/crc/methods/#operation/UpdateaManagedRoom)
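
The CRC scopes show the naming pattern that appears to run through this reference: a resource, an optional action, and an optional `admin` or `master` suffix. A minimal parsing sketch, assuming that pattern holds; it is inferred from the names listed here rather than from a published grammar, and `Scope`, `parse_scope`, and the `"user"` label are hypothetical.

```python
from typing import NamedTuple, Optional


class Scope(NamedTuple):
    """Hypothetical structure for a parsed classic scope name."""
    resource: str
    action: Optional[str]
    level: str


def parse_scope(name: str) -> Scope:
    """Hypothetical helper: split a name shaped like resource[:action][:level]."""
    resource, *rest = name.split(":")
    # Assumption: a name without an admin/master suffix is labeled "user".
    level = rest.pop() if rest and rest[-1] in ("admin", "master") else "user"
    # master scopes such as crc_rooms:master carry no action segment.
    action = rest[0] if rest else None
    return Scope(resource, action, level)


print(parse_scope("crc_rooms:master"))
# Scope(resource='crc_rooms', action=None, level='master')
print(parse_scope("crc_rooms:read:admin"))
# Scope(resource='crc_rooms', action='read', level='admin')
```

Names such as `imchat:bot` fit the pattern only loosely, so the parsed fields work better as a grouping aid than as a permission check.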

## Contact Center

### contact_center_attachment:read:admin

View your contact center attachment information

**Associated APIs:**

- [Get an engagement's attachments](/docs/api/rest/reference/contact-center/methods/#operation/ListAttachments)

### contact_center_flow:write:admin

Manage contact center flows and their entry points

**Associated APIs:**

- [Delete a flow](/docs/api/rest/reference/contact-center/methods/#operation/DeleteFlow)
- [Edit a flow](/docs/api/rest/reference/contact-center/methods/#operation/EditFlow)
- [Publish a flow](/docs/api/rest/reference/contact-center/methods/#operation/PublishFlow)
- [Remove flow entry points](/docs/api/rest/reference/contact-center/methods/#operation/RemoveFlowEntryPoints)
- [Import a flow](/docs/api/rest/reference/contact-center/methods/#operation/ImportFlow)
- [Add flow entry points](/docs/api/rest/reference/contact-center/methods/#operation/AddFlowEntryPoints)

### contact_center_messaging:read:admin

View contact center message history

**Associated APIs:**

- [List work item message history](/docs/api/rest/reference/contact-center/methods/#operation/getWorkItemMessageHistory)
- [List email message history](/docs/api/rest/reference/contact-center/methods/#operation/getEmailMessageHistory)
- [List message history](/docs/api/rest/reference/contact-center/methods/#operation/getMessageHistory)

### contact_center_messaging:write:admin

Send contact center messages

**Associated APIs:**

- [Send a message](/docs/api/rest/reference/contact-center/methods/#operation/SendaMessage)

### contact_center_routing_profile:write:admin

Create, update, and delete agent and consumer routing profiles

**Associated APIs:**

- [Update a consumer routing profile's details](/docs/api/rest/reference/contact-center/methods/#operation/Updateaconsumerroutingprofile'sdetails)
- [Delete an agent routing profile](/docs/api/rest/reference/contact-center/methods/#operation/Deleteanagentroutingprofile)
- [Create an agent routing profile](/docs/api/rest/reference/contact-center/methods/#operation/Createanagentroutingprofile)
- [Update an agent routing profile's details](/docs/api/rest/reference/contact-center/methods/#operation/Updateanagentroutingprofile'sdetails)
- [Delete a consumer routing profile](/docs/api/rest/reference/contact-center/methods/#operation/Deleteaconsumerroutingprofile)
- [Create a consumer routing profile](/docs/api/rest/reference/contact-center/methods/#operation/Createaconsumerroutingprofile)

### contact_center_team:read:admin

View your contact center team information

**Associated APIs:**

- [List teams](/docs/api/rest/reference/contact-center/methods/#operation/listTeams)
- [List team's parent teams](/docs/api/rest/reference/contact-center/methods/#operation/getTeamParentTeams)
- [Get a team](/docs/api/rest/reference/contact-center/methods/#operation/getTeamDetail)
- [List team supervisors](/docs/api/rest/reference/contact-center/methods/#operation/listTeamSupervisors)
- [List a team's child teams](/docs/api/rest/reference/contact-center/methods/#operation/getTeamChildTeams)
- [List team agents](/docs/api/rest/reference/contact-center/methods/#operation/listTeamAgents)

### contact_center_team:write:admin

Manage your contact center team information

**Associated APIs:**

- [Create a team](/docs/api/rest/reference/contact-center/methods/#operation/CreateTeam)
- [Assign team supervisors](/docs/api/rest/reference/contact-center/methods/#operation/assignTeamSupervisors)
- [Assign team agents](/docs/api/rest/reference/contact-center/methods/#operation/assignTeamAgents)
- [Delete a team](/docs/api/rest/reference/contact-center/methods/#operation/deleteTeam)
- [Unassign team agents](/docs/api/rest/reference/contact-center/methods/#operation/unassignTeamAgents)
- [Update a team](/docs/api/rest/reference/contact-center/methods/#operation/Updateateam)
- [Move a team](/docs/api/rest/reference/contact-center/methods/#operation/moveTeam)
- [Unassign team supervisors](/docs/api/rest/reference/contact-center/methods/#operation/unassignTeamSupervisors)

### contact_center_user_template:read:admin

View the details of all contact center user templates

**Associated APIs:**

- [Get a user template](/docs/api/rest/reference/contact-center/methods/#operation/Getanusertemplate)

### contact_center_user_template:write:admin

View and manage the details of all contact center user templates

**Associated APIs:**

- [Update a user template](/docs/api/rest/reference/contact-center/methods/#operation/updateAUserTemplate)
- [Create a user template](/docs/api/rest/reference/contact-center/methods/#operation/createAUserTemplate)
- [Delete a user template](/docs/api/rest/reference/contact-center/methods/#operation/deleteAUserTemplate)

## Contact Center (continued)

### contact_center_asset_library:read:admin

View your contact center asset library information

**Associated APIs:**

- [List assets](/docs/api/rest/reference/contact-center/methods/#operation/listAssets)
- [List asset categories](/docs/api/rest/reference/contact-center/methods/#operation/listAssetCategories)
- [Get an asset](/docs/api/rest/reference/contact-center/methods/#operation/getAnAsset)
- [Get an asset category](/docs/api/rest/reference/contact-center/methods/#operation/getAnAssetCategory)

### contact_center_asset_library:write:admin

Manage your contact center asset library information

**Associated APIs:**

- [Create an asset](/docs/api/rest/reference/contact-center/methods/#operation/createAnAsset)
- [Delete an asset](/docs/api/rest/reference/contact-center/methods/#operation/deleteAnAsset)
- [Update an asset](/docs/api/rest/reference/contact-center/methods/#operation/updateAnAsset)
- [Delete an asset category](/docs/api/rest/reference/contact-center/methods/#operation/deleteAnAssetCategory)
- [Create an asset category](/docs/api/rest/reference/contact-center/methods/#operation/createAnAssetCategory)
- [Update an asset category](/docs/api/rest/reference/contact-center/methods/#operation/updateAnAssetCategory)
- [Delete asset items](/docs/api/rest/reference/contact-center/methods/#operation/Deleteassetitems)
- [Duplicate an asset](/docs/api/rest/reference/contact-center/methods/#operation/duplicateAnAsset)

### contact_center_contact:read:admin

View address book information

**Associated APIs:**

- [List address books](/docs/api/rest/reference/contact-center/methods/#operation/listAddressBooks)
- [Get an address book unit](/docs/api/rest/reference/contact-center/methods/#operation/getUnit)
- [List address book units](/docs/api/rest/reference/contact-center/methods/#operation/listUnits)
- [List a contact's custom fields](/docs/api/rest/reference/contact-center/methods/#operation/ListContactCustomFields)
- [List an address book's custom fields](/docs/api/rest/reference/contact-center/methods/#operation/Listaddressbookcustomfields)
- [Get an address book](/docs/api/rest/reference/contact-center/methods/#operation/getAddressBook)
- [Get an address book contact](/docs/api/rest/reference/contact-center/methods/#operation/getContact)
- [List address book contacts](/docs/api/rest/reference/contact-center/methods/#operation/listContacts)
- [Get an address book's custom field](/docs/api/rest/reference/contact-center/methods/#operation/Getaaddressbookcustomfield)

### contact_center_contact:write:admin

Update address book information

**Associated APIs:**

- [Update an address book unit](/docs/api/rest/reference/contact-center/methods/#operation/updateUnit)
- [Update an address book contact](/docs/api/rest/reference/contact-center/methods/#operation/updateContact)
- [Update an address book custom field](/docs/api/rest/reference/contact-center/methods/#operation/Updateacustomfield)
- [Create an address book contact](/docs/api/rest/reference/contact-center/methods/#operation/createContact)
- [Create an address book unit](/docs/api/rest/reference/contact-center/methods/#operation/createUnit)
- [Create an address book custom field](/docs/api/rest/reference/contact-center/methods/#operation/Createacustomfield)
- [Delete an address book contact](/docs/api/rest/reference/contact-center/methods/#operation/contactDelete)
- [Delete an address book custom field](/docs/api/rest/reference/contact-center/methods/#operation/Deleteancustomfield)
- [Delete an address book unit](/docs/api/rest/reference/contact-center/methods/#operation/deleteUnit)
- [Delete an address book](/docs/api/rest/reference/contact-center/methods/#operation/deleteAddressBook)
- [Create an address book](/docs/api/rest/reference/contact-center/methods/#operation/createAddressBook)
- [Update an address book](/docs/api/rest/reference/contact-center/methods/#operation/updateAddressBook)

### contact_center_disposition:read:admin

View your contact center disposition information

**Associated APIs:**

- [Get a disposition set](/docs/api/rest/reference/contact-center/methods/#operation/getSet)
- [List disposition sets](/docs/api/rest/reference/contact-center/methods/#operation/listSets)
- [Get a disposition](/docs/api/rest/reference/contact-center/methods/#operation/getDisposition)
- [List dispositions](/docs/api/rest/reference/contact-center/methods/#operation/listDispositions)

### contact_center_disposition:write:admin

Manage your contact center disposition information

**Associated APIs:**

- [Create a disposition set](/docs/api/rest/reference/contact-center/methods/#operation/createSet)
- [Delete a disposition](/docs/api/rest/reference/contact-center/methods/#operation/deleteDisposition)
- [Update a disposition](/docs/api/rest/reference/contact-center/methods/#operation/updateDisposition)
- [Delete a disposition set](/docs/api/rest/reference/contact-center/methods/#operation/deleteSet)
- [Update a disposition set](/docs/api/rest/reference/contact-center/methods/#operation/updateSet)
- [Create a disposition](/docs/api/rest/reference/contact-center/methods/#operation/createDisposition)

### contact_center_engagement:read:admin

View all contact center engagement information

**Associated APIs:**

- [Poll an engagement recording's status](/docs/api/rest/reference/contact-center/methods/#operation/EngagementRecordingStatus)
- [Get an engagement's survey](/docs/api/rest/reference/contact-center/methods/#operation/getEngagementSurvey)

### contact_center_engagement:write:admin

Manage all contact center engagement information

**Associated APIs:**

- [Control an engagement's recording](/docs/api/rest/reference/contact-center/methods/#operation/engagementRecordingControl)
- [Update an engagement](/docs/api/rest/reference/contact-center/methods/#operation/updateEngagement)
- [Start an engagement](/docs/api/rest/reference/contact-center/methods/#operation/Startworkitemengagement)

### contact_center_flow:read:admin

View all contact center flow information

**Associated APIs:**

- [List the closures' flows](/docs/api/rest/reference/contact-center/methods/#operation/listClosureSetFlows)
- [List flows](/docs/api/rest/reference/contact-center/methods/#operation/listFlows)
- [Export a flow](/docs/api/rest/reference/contact-center/methods/#operation/ExportFlow)
- [List entry points](/docs/api/rest/reference/contact-center/methods/#operation/ListentryPoints)
- [List flow's entry points](/docs/api/rest/reference/contact-center/methods/#operation/ListFlowEntryPoints)
- [Get a flow](/docs/api/rest/reference/contact-center/methods/#operation/getAFlow)
- [List the business hours' flows](/docs/api/rest/reference/contact-center/methods/#operation/listBusinessHourFlows)

### contact_center_inbox:read:admin

View all contact center inbox information

**Associated APIs:**

- [List an inbox's messages](/docs/api/rest/reference/contact-center/methods/#operation/listInboxMessages)
- [Get an inbox](/docs/api/rest/reference/contact-center/methods/#operation/getInbox)
- [List inboxes](/docs/api/rest/reference/contact-center/methods/#operation/listInbox)
- [Get inbox email notification list](/docs/api/rest/reference/contact-center/methods/#operation/Getinboxemailnotificationlist)
- [List an account's inbox messages](/docs/api/rest/reference/contact-center/methods/#operation/listInboxesMessages)

### contact_center_inbox:write:admin

Manage all contact center inbox information

**Associated APIs:**

- [Update an inbox](/docs/api/rest/reference/contact-center/methods/#operation/inboxUpdate)
- [Delete an inbox's messages](/docs/api/rest/reference/contact-center/methods/#operation/inboxMessagesDelete)
- [Delete inboxes](/docs/api/rest/reference/contact-center/methods/#operation/inboxesDelete)
- [Update an inbox email notification](/docs/api/rest/reference/contact-center/methods/#operation/Updateaninboxemailnotification)
- [Create an inbox](/docs/api/rest/reference/contact-center/methods/#operation/inboxCreate)
- [Delete inbox messages](/docs/api/rest/reference/contact-center/methods/#operation/inboxesMessagesDelete)
- [Delete an inbox message](/docs/api/rest/reference/contact-center/methods/#operation/inboxMessageDelete)

### contact_center_note:read:admin

View all contact center note information

**Associated APIs:**

- [List notes](/docs/api/rest/reference/contact-center/methods/#operation/notes)
- [Get a note](/docs/api/rest/reference/contact-center/methods/#operation/getNote)
- [List engagement notes](/docs/api/rest/reference/contact-center/methods/#operation/engagementNotes)

### contact_center_note:write

Manage all contact center note information

**Associated APIs:**

- [Update a note](/docs/api/rest/reference/contact-center/methods/#operation/noteUpdate)

### contact_center_operating_hours:read:admin

View all contact center operating hours information

**Associated APIs:**

- [List business hours](/docs/api/rest/reference/contact-center/methods/#operation/listBusinessHours)
- [Get a closure set](/docs/api/rest/reference/contact-center/methods/#operation/getAClosureSet)
- [List closures](/docs/api/rest/reference/contact-center/methods/#operation/listClosures)
- [Get business hours](/docs/api/rest/reference/contact-center/methods/#operation/getABusinessHour)

### contact_center_operating_hours:write:admin

Manage all contact center operating hours information

**Associated APIs:**

- [Create business hours](/docs/api/rest/reference/contact-center/methods/#operation/businessHourCreate)
- [Delete business hours](/docs/api/rest/reference/contact-center/methods/#operation/businessHourDelete)
- [Update business hours](/docs/api/rest/reference/contact-center/methods/#operation/businessHourUpdate)
- [Create a closure set](/docs/api/rest/reference/contact-center/methods/#operation/closuresSetCreate)
- [Delete a closure set](/docs/api/rest/reference/contact-center/methods/#operation/closureSetDelete)
- [Update a closure set](/docs/api/rest/reference/contact-center/methods/#operation/closureSetUpdate)

### contact_center_operation_logs:read:admin

View contact center operation logs

**Associated APIs:**

- [List operation logs](/docs/api/rest/reference/contact-center/methods/#operation/listOperationLogs)

### contact_center_outbound_campaign:delete:admin

Delete outbound campaigns

**Associated APIs:**

- [Delete an outbound campaign](/docs/api/rest/reference/contact-center/methods/#operation/deleteOutboundCampaign)

### contact_center_outbound_campaign:read:admin

View outbound campaigns

**Associated APIs:**

- [List outbound campaigns](/docs/api/rest/reference/contact-center/methods/#operation/listOutboundCampaigns)
- [Get an outbound campaign](/docs/api/rest/reference/contact-center/methods/#operation/getOutboundCampaign)

### contact_center_outbound_campaign:update:admin

Update outbound campaigns

**Associated APIs:**

- [Update an outbound campaign](/docs/api/rest/reference/contact-center/methods/#operation/updateOutboundCampaign)

### contact_center_outbound_campaign:write:admin

Create outbound campaigns and update their status

**Associated APIs:**

- [Update an outbound campaign status](/docs/api/rest/reference/contact-center/methods/#operation/Updateanoutboundcampaignstatus)
- [Create an outbound campaign](/docs/api/rest/reference/contact-center/methods/#operation/createOutboundCampaign)
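
Outbound campaigns split their operations across four scopes (`delete`, `read`, `update`, `write`). A minimal sketch that derives the scopes a workflow would request, using the operation IDs from the links above; `CAMPAIGN_ACTIONS`, `scopes_for`, and the sample workflow are hypothetical.

```python
# Hypothetical lookup table: operation ID -> action segment of its scope.
CAMPAIGN_ACTIONS = {
    "deleteOutboundCampaign": "delete",
    "listOutboundCampaigns": "read",
    "getOutboundCampaign": "read",
    "updateOutboundCampaign": "update",
    "Updateanoutboundcampaignstatus": "write",
    "createOutboundCampaign": "write",
}


def scopes_for(operations: list[str]) -> list[str]:
    """Hypothetical helper: sorted, de-duplicated scopes for the given operations."""
    return sorted({
        f"contact_center_outbound_campaign:{CAMPAIGN_ACTIONS[op]}:admin"
        for op in operations
    })


# Hypothetical workflow: create a campaign, change its status, read it back.
workflow = [
    "createOutboundCampaign",
    "Updateanoutboundcampaignstatus",
    "getOutboundCampaign",
]
for scope in scopes_for(workflow):
    print(scope)
# contact_center_outbound_campaign:read:admin
# contact_center_outbound_campaign:write:admin
```

Changing a campaign's status is listed under `write`, not `update`, which is easy to miss when guessing scopes from operation names.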

### contact_center_outbound_campaign_contactlist:read:admin

View campaign contact lists

**Associated APIs:**

- [Get a campaign contact list](/docs/api/rest/reference/contact-center/methods/#operation/getCampaignContactList)
- [List campaign contact lists](/docs/api/rest/reference/contact-center/methods/#operation/listCampaignContactLists)

### contact_center_outbound_campaign_contactlist:write:admin

Create, update, and remove campaign contact lists

**Associated APIs:**

- [Create a campaign contact list](/docs/api/rest/reference/contact-center/methods/#operation/createCampaignContactList)
- [Update a campaign contact list](/docs/api/rest/reference/contact-center/methods/#operation/updateCampaignContactList)
- [Remove a campaign contact list](/docs/api/rest/reference/contact-center/methods/#operation/deleteCampaignContactList)

### contact_center_outbound_campaign_contacts:read:admin

View contacts on a campaign contact list

**Associated APIs:**

- [Get a campaign contact list's contact](/docs/api/rest/reference/contact-center/methods/#operation/getCampaignContactListContact)
- [List campaign contact list contacts](/docs/api/rest/reference/contact-center/methods/#operation/listCampaignContactListContacts)

### contact_center_outbound_campaign_contacts:write:admin

Create, update, and remove contacts on a campaign contact list

**Associated APIs:**

- [Create a campaign contact list's contact](/docs/api/rest/reference/contact-center/methods/#operation/createCampaignContactListContact)
- [Update contact on a campaign contact list](/docs/api/rest/reference/contact-center/methods/#operation/updateCampaignContactListContact)
- [Remove campaign contact list's contact](/docs/api/rest/reference/contact-center/methods/#operation/deleteCampaigncontactListContact)

### contact_center_preference:read:admin

View your contact center preference information

**Associated APIs:**

- [List system statuses](/docs/api/rest/reference/contact-center/methods/#operation/listSystemStatus)
- [Get a system status](/docs/api/rest/reference/contact-center/methods/#operation/getAStatus)

### contact_center_preference:write:admin

Manage your contact center preference information

**Associated APIs:**

- [Update a system status](/docs/api/rest/reference/contact-center/methods/#operation/updateSystemStatus)
- [Create a system status](/docs/api/rest/reference/contact-center/methods/#operation/createSystemStatus)
- [Delete a system status](/docs/api/rest/reference/contact-center/methods/#operation/deleteSystemStatus)

### contact_center_queue:read:admin

View your contact center queue information

**Associated APIs:**

- [List a queue's scheduled callbacks availability](/docs/api/rest/reference/contact-center/methods/#operation/Listqueuescheduledcallbacksavailability)
- [List queue templates](/docs/api/rest/reference/contact-center/methods/#operation/Listqueuetemplates)
- [List queue disposition sets](/docs/api/rest/reference/contact-center/methods/#operation/getQueueDispositionSets)
- [Get a closure set](/docs/api/rest/reference/contact-center/methods/#operation/getAClosureSet)
- [List queue supervisors](/docs/api/rest/reference/contact-center/methods/#operation/getQueueSupervisors)
- [List closures](/docs/api/rest/reference/contact-center/methods/#operation/listClosures)
- [List queue dispositions](/docs/api/rest/reference/contact-center/methods/#operation/getQueueDispositions)
- [List business hours](/docs/api/rest/reference/contact-center/methods/#operation/listBusinessHours)
- [List queue agents](/docs/api/rest/reference/contact-center/methods/#operation/getQueueAgents)
- [Get inbox access queues](/docs/api/rest/reference/contact-center/methods/#operation/listInboxQueues)
- [List the business hours' queues](/docs/api/rest/reference/contact-center/methods/#operation/listBusinessHourQueues)
- [Get a queue](/docs/api/rest/reference/contact-center/methods/#operation/getAQueue)
- [List the closures' queues](/docs/api/rest/reference/contact-center/methods/#operation/listClosureSetQueues)
- [Get a queue's operating hours](/docs/api/rest/reference/contact-center/methods/#operation/getAQueueOperatingHours)
- [Get business hours](/docs/api/rest/reference/contact-center/methods/#operation/getABusinessHour)
- [List queues](/docs/api/rest/reference/contact-center/methods/#operation/listQueues)

### contact_center_queue:write:admin

Manage your contact center queue information

**Associated APIs:**

- [Unassign a queue team](/docs/api/rest/reference/contact-center/methods/#operation/deleteQueueTeam)
- [Delete a queue's interrupt menu configuration](/docs/api/rest/reference/contact-center/methods/#operation/deleteQueueInterruptMenu)
- [Unassign multiple teams in a queue](/docs/api/rest/reference/contact-center/methods/#operation/batchDeleteQueueTeams)
- [Assign queue dispositions](/docs/api/rest/reference/contact-center/methods/#operation/assignQueueDispositions)
- [Batch create queues with a template](/docs/api/rest/reference/contact-center/methods/#operation/Batchcreatequeueswithatemplate)
- [Unassign a queue agent](/docs/api/rest/reference/contact-center/methods/#operation/deleteQueueAgent)
- [Update a queue](/docs/api/rest/reference/contact-center/methods/#operation/queueUpdate)
- [Update a queue's operating hours](/docs/api/rest/reference/contact-center/methods/#operation/QueueOperatingHoursUpdate)
- [Create business hours](/docs/api/rest/reference/contact-center/methods/#operation/businessHourCreate)
- [Unassign a queue supervisor](/docs/api/rest/reference/contact-center/methods/#operation/deleteQueueSupervisor)
- [Batch delete queues](/docs/api/rest/reference/contact-center/methods/#operation/Batchdeletequeues)
- [Assign queue teams](/docs/api/rest/reference/contact-center/methods/#operation/assignQueueTeams)
- [Unassign a queue disposition set](/docs/api/rest/reference/contact-center/methods/#operation/deleteQueueDispositionSet)
- [Remove inbox access queues](/docs/api/rest/reference/contact-center/methods/#operation/unassignInboxQueues)
- [Update a queue's interrupt settings](/docs/api/rest/reference/contact-center/methods/#operation/updateQueueInterrupts)
- [Assign inbox access queues](/docs/api/rest/reference/contact-center/methods/#operation/assignInboxQueues)
- [Delete an attendee from a scheduled callback event](/docs/api/rest/reference/contact-center/methods/#operation/Deleteascheduledcallbackforanattendee)
- [Schedule a callback on a queue](/docs/api/rest/reference/contact-center/methods/#operation/Scheduleacallbackonaqueue)
- [Unassign a queue disposition](/docs/api/rest/reference/contact-center/methods/#operation/deleteQueueDisposition)
- [Update a queue agent](/docs/api/rest/reference/contact-center/methods/#operation/updateQueueAgent)
- [Delete a queue](/docs/api/rest/reference/contact-center/methods/#operation/queueDelete)
- [Create a closure set](/docs/api/rest/reference/contact-center/methods/#operation/closuresSetCreate)
- [Create a queue](/docs/api/rest/reference/contact-center/methods/#operation/queueCreate)
- [Assign queue disposition sets](/docs/api/rest/reference/contact-center/methods/#operation/assignQueueDispositionSets)
- [Assign queue agents](/docs/api/rest/reference/contact-center/methods/#operation/assignQueueAgents)
- [Assign a queue menu-based interrupt](/docs/api/rest/reference/contact-center/methods/#operation/assignQueueMenuBasedInterrupt)
- [Assign queue supervisors](/docs/api/rest/reference/contact-center/methods/#operation/assignQueueSupervisors)

### contact_center_recording:read

View your contact center recording information

**Associated APIs:**

- [List queue recordings](/docs/api/rest/reference/contact-center/methods/#operation/listQueueRecordings)
- [List a user's recordings](/docs/api/rest/reference/contact-center/methods/#operation/listUserRecordings)

### contact_center_recording:read:admin

View all contact center recording information

**Associated APIs:**

- [List recordings](/docs/api/rest/reference/contact-center/methods/#operation/listRecordings)
- [List a user's recordings](/docs/api/rest/reference/contact-center/methods/#operation/listUserRecordings)
- [List queue recordings](/docs/api/rest/reference/contact-center/methods/#operation/listQueueRecordings)
- [List engagement recordings](/docs/api/rest/reference/contact-center/methods/#operation/listEngagementRecordings)

### contact_center_recording:write:admin

Manage all contact center recording information

**Associated APIs:**

- [Delete a recording](/docs/api/rest/reference/contact-center/methods/#operation/deleteRecording)
- [Delete engagement recordings](/docs/api/rest/reference/contact-center/methods/#operation/deleteEngagementRecordings)
- [Delete queue recordings](/docs/api/rest/reference/contact-center/methods/#operation/deleteQueueRecordings)
- [Delete a user's recordings](/docs/api/rest/reference/contact-center/methods/#operation/deleteUserRecordings)
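
The recording scopes above overlap: some list operations accept either read scope, while deletions are listed only under `contact_center_recording:write:admin`. A minimal sketch of a pre-flight check, assuming the token response carries a space-delimited `scope` string as in RFC 6749. The operation IDs come from the links above; `can_call` is a hypothetical helper, not part of any Zoom SDK.

```python
READ = "contact_center_recording:read"
READ_ADMIN = "contact_center_recording:read:admin"
WRITE_ADMIN = "contact_center_recording:write:admin"

# Operation ID -> scopes that list it as an associated API.
RECORDING_SCOPES = {
    "listQueueRecordings": {READ, READ_ADMIN},
    "listUserRecordings": {READ, READ_ADMIN},
    "listRecordings": {READ_ADMIN},
    "listEngagementRecordings": {READ_ADMIN},
    "deleteRecording": {WRITE_ADMIN},
    "deleteEngagementRecordings": {WRITE_ADMIN},
    "deleteQueueRecordings": {WRITE_ADMIN},
    "deleteUserRecordings": {WRITE_ADMIN},
}


def can_call(operation: str, token_scope: str) -> bool:
    """Hypothetical helper: True if any granted scope lists the operation."""
    # Assumption: the granted scopes arrive as one space-delimited string.
    granted = set(token_scope.split())
    return bool(RECORDING_SCOPES[operation] & granted)
```

Comparing whole scope names matters here, because `contact_center_recording:read` is a prefix of `contact_center_recording:read:admin` and a substring check would confuse the two.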

### contact_center_region:read:admin

View all contact center region information

**Associated APIs:**

- [Get a region](/docs/api/rest/reference/contact-center/methods/#operation/GetARegion)
- [List regions](/docs/api/rest/reference/contact-center/methods/#operation/ListRegions)
- [List a region's users](/docs/api/rest/reference/contact-center/methods/#operation/ListRegion'sUsers)

### contact_center_region:write:admin

Manage all contact center region information

**Associated APIs:**

- [Delete a region](/docs/api/rest/reference/contact-center/methods/#operation/DeleteARegion)
- [Update a region](/docs/api/rest/reference/contact-center/methods/#operation/UpdateARegion)
- [Create a region](/docs/api/rest/reference/contact-center/methods/#operation/CreateARegion)
- [Assign users to a region](/docs/api/rest/reference/contact-center/methods/#operation/AssignUsersToARegion)

### contact_center_report:read:admin

View all contact center report information

**Associated APIs:**

- [List historical queue's agents reports](/docs/api/rest/reference/contact-center/methods/#operation/listQueueAgentMetric)
- [List agent's status history reports](/docs/api/rest/reference/contact-center/methods/#operation/listAgentStatusHistory)
- [Get an engagement's events](/docs/api/rest/reference/contact-center/methods/#operation/getEngagementEvents)
- [List historical outbound dialer performance dataset data](/docs/api/rest/reference/contact-center/methods/#operation/Listhistoricaloutbounddialerperformancedatasetdata)
- [List historical disposition dataset data](/docs/api/rest/reference/contact-center/methods/#operation/Listhistoricaldispositiondatasetdata)
- [Get an engagement](/docs/api/rest/reference/contact-center/methods/#operation/getEngagement)
- [List historical queue reports](/docs/api/rest/reference/contact-center/methods/#operation/listHistoricalQueueMetric)
- [List historical engagement dataset data](/docs/api/rest/reference/contact-center/methods/#operation/Listengagementdatasetdata)
- [List historical detail reports](/docs/api/rest/reference/contact-center/methods/#operation/listHistoricalDetailMetric)
- [List historical queue performance dataset data](/docs/api/rest/reference/contact-center/methods/#operation/Listhistoricalqueueperformancedatasetdata)
- [List historical flow performance dataset data](/docs/api/rest/reference/contact-center/methods/#operation/Listhistoricalflowperformancedatasetdata)
- [List historical agent timecard dataset data](/docs/api/rest/reference/contact-center/methods/#operation/Listhistoricalagenttimecarddatasetdata)
- [List agent leg reports](/docs/api/rest/reference/contact-center/methods/#operation/listAgentLegMetric)
- [List agent's time sheet reports](/docs/api/rest/reference/contact-center/methods/#operation/listAgentTimeSheet)
- [List historical agent reports by queue](/docs/api/rest/reference/contact-center/methods/#operation/listQueueAgentsMetrics)
- [List engagements](/docs/api/rest/reference/contact-center/methods/#operation/listEngagements)
- [List historical Zoom Phone to Contact Center call journey data](/docs/api/rest/reference/contact-center/methods/#operation/ListhistoricalZoomphonetozcccalljourneydata)
- [List historical engagement log data](/docs/api/rest/reference/contact-center/methods/#operation/Listhistoricalengagementlogs)
- [List historical agent performance dataset data](/docs/api/rest/reference/contact-center/methods/#operation/Listhistoricalagentperformancedatasetdata)

### contact_center_role:read:admin

View your contact center role information

**Associated APIs:**

- [Get a role](/docs/api/rest/reference/contact-center/methods/#operation/getRole)
- [List users of a role](/docs/api/rest/reference/contact-center/methods/#operation/getRoleUsers)
- [List roles](/docs/api/rest/reference/contact-center/methods/#operation/listRoles)

### contact_center_role:write:admin

Manage your contact center role information

**Associated APIs:**

- [Delete a role](/docs/api/rest/reference/contact-center/methods/#operation/deleteRole)
- [Assign a role](/docs/api/rest/reference/contact-center/methods/#operation/assignRoleUsers)
- [Delete role privileges](/docs/api/rest/reference/contact-center/methods/#operation/Deleteroleprivileges)
- [Update a role](/docs/api/rest/reference/contact-center/methods/#operation/updateRole)
- [Create a role](/docs/api/rest/reference/contact-center/methods/#operation/createRole)
- [Unassign a role](/docs/api/rest/reference/contact-center/methods/#operation/deleteRoleUser)
- [Duplicate a role](/docs/api/rest/reference/contact-center/methods/#operation/Duplicatearole)

### contact_center_routing_profile:read:admin

View routing profile information

**Associated APIs:**

- [Get a consumer routing profile](/docs/api/rest/reference/contact-center/methods/#operation/Getaconsumerroutingprofile)
- [List agent routing profiles](/docs/api/rest/reference/contact-center/methods/#operation/Listagentroutingprofiles)
- [Get an agent routing profile](/docs/api/rest/reference/contact-center/methods/#operation/getAgentRoutingProfile)
- [List consumer routing profiles](/docs/api/rest/reference/contact-center/methods/#operation/Listconsumerroutingprofiles)

### contact_center_skill:read:admin

View all contact center skill information

**Associated APIs:**

- [List user's skills](/docs/api/rest/reference/contact-center/methods/#operation/ListAUserSkills)
- [Get a skill](/docs/api/rest/reference/contact-center/methods/#operation/getSkill)
- [Get a skill category](/docs/api/rest/reference/contact-center/methods/#operation/getSkillCategory)
- [List skills](/docs/api/rest/reference/contact-center/methods/#operation/listSkills)
- [List skill categories](/docs/api/rest/reference/contact-center/methods/#operation/listSkillCategory)

### contact_center_skill:write:admin

Manage all contact center skill information

**Associated APIs:**

- [Update a skill category](/docs/api/rest/reference/contact-center/methods/#operation/SkillCategoryUpdate)
- [Create a skill category](/docs/api/rest/reference/contact-center/methods/#operation/SkillCategoryCreate)
- [Delete a skill category](/docs/api/rest/reference/contact-center/methods/#operation/SkillCategoryDelete)
- [Update a skill](/docs/api/rest/reference/contact-center/methods/#operation/skillNameUpdate)
- [Assign user's skills](/docs/api/rest/reference/contact-center/methods/#operation/assignSkills)
- [Create a skill](/docs/api/rest/reference/contact-center/methods/#operation/skillCreate)
- [Delete a skill](/docs/api/rest/reference/contact-center/methods/#operation/skillDelete)
- [Unassign user's skill](/docs/api/rest/reference/contact-center/methods/#operation/deleteASkill)

### contact_center_sms:master

View sub account's SMS log information

**Associated APIs:**

- [List SMS logs](/docs/api/rest/reference/contact-center/ma/#operation/listSMS)

### contact_center_sms:read:admin

View all contact center SMS log information

**Associated APIs:**

- [List SMS logs](/docs/api/rest/reference/contact-center/methods/#operation/listSMS)
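
Both SMS scopes list the same `listSMS` operation, but `contact_center_sms:master` links to the master account (`ma`) reference and targets a sub account. A sketch of choosing the scope and URL together, assuming the base URL `https://api.zoom.us/v2`, the path `/contact_center/sms`, and an `/accounts/{accountId}` prefix for master account calls. Confirm all three against the linked pages; `sms_logs_target` is a hypothetical helper.

```python
from typing import Optional, Tuple
from urllib.parse import quote

# Assumptions: base URL and path are not stated in this scope list.
BASE_URL = "https://api.zoom.us/v2"
SMS_PATH = "/contact_center/sms"


def sms_logs_target(sub_account_id: Optional[str] = None) -> Tuple[str, str]:
    """Hypothetical helper: return (required scope, request URL)."""
    if sub_account_id is None:
        # Logs for the caller's own account.
        return "contact_center_sms:read:admin", BASE_URL + SMS_PATH
    # Assumption: master account calls prefix the path with /accounts/{accountId}.
    account = quote(sub_account_id, safe="")
    return "contact_center_sms:master", f"{BASE_URL}/accounts/{account}{SMS_PATH}"
```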

### contact_center_user:read:admin

View all contact center users' details

**Associated APIs:**

- [List users of a skill](/docs/api/rest/reference/contact-center/methods/#operation/listSkillUsers)
- [List user's devices](/docs/api/rest/reference/contact-center/methods/#operation/Listuserdevices)
- [List users' profiles](/docs/api/rest/reference/contact-center/methods/#operation/users)
- [Get a user's profile](/docs/api/rest/reference/contact-center/methods/#operation/userGet)
- [List user's queues](/docs/api/rest/reference/contact-center/methods/#operation/listUserQueues)
- [List user templates](/docs/api/rest/reference/contact-center/methods/#operation/ListUserTemplates)
- [Get an inbox's users](/docs/api/rest/reference/contact-center/methods/#operation/listInboxUsers)

### contact_center_user:write:admin

View and manage all contact center users' details

**Associated APIs:**

- [Update a user's profile](/docs/api/rest/reference/contact-center/methods/#operation/userUpdate)
- [Assign inbox access users](/docs/api/rest/reference/contact-center/methods/#operation/assignInboxUsers)
- [Batch update user status](/docs/api/rest/reference/contact-center/methods/#operation/Batchupdateuserstatus)
- [Unassign inbox access users](/docs/api/rest/reference/contact-center/methods/#operation/unassignInboxUsers)
- [Batch delete user profiles](/docs/api/rest/reference/contact-center/methods/#operation/batchDeleteUsers)
- [Create a user's profile](/docs/api/rest/reference/contact-center/methods/#operation/createUser)
- [Batch create user profiles](/docs/api/rest/reference/contact-center/methods/#operation/BatchCreateUsers)
- [Batch update user profiles](/docs/api/rest/reference/contact-center/methods/#operation/BatchUpdateUsers)
- [Update a user's status](/docs/api/rest/reference/contact-center/methods/#operation/Updateauser'sstatus)
- [Delete a user's profile](/docs/api/rest/reference/contact-center/methods/#operation/userDelete)
- [Command control of a user](/docs/api/rest/reference/contact-center/methods/#operation/userControl)

### contact_center_variable:read:admin

View all contact center variable information

**Associated APIs:**

- [Get a variable](/docs/api/rest/reference/contact-center/methods/#operation/variableGet)
- [Get a variable group](/docs/api/rest/reference/contact-center/methods/#operation/getAVariableGroup)
- [List variable groups](/docs/api/rest/reference/contact-center/methods/#operation/listVariableGroups)
- [List variables](/docs/api/rest/reference/contact-center/methods/#operation/variables)

### contact_center_variable:write:admin

Manage all contact center variable information

**Associated APIs:**

- [Create a variable](/docs/api/rest/reference/contact-center/methods/#operation/createVariable)
- [Create a variable group](/docs/api/rest/reference/contact-center/methods/#operation/createVariableGroup)
- [Update a variable](/docs/api/rest/reference/contact-center/methods/#operation/variableUpdate)
- [Update a variable group](/docs/api/rest/reference/contact-center/methods/#operation/updateVariableGroup)
- [Delete a variable](/docs/api/rest/reference/contact-center/methods/#operation/variableDelete)
- [Delete a variable group](/docs/api/rest/reference/contact-center/methods/#operation/DeleteGroup)

### contact_center_variable_log:read:admin

View variable log information

**Associated APIs:**

- [List variable logs](/docs/api/rest/reference/contact-center/methods/#operation/listVariableLogs)
- [Get a variable log](/docs/api/rest/reference/contact-center/methods/#operation/getVariableLog)

### contact_center_variable_log:write:admin

Manage variable log information

**Associated APIs:**

- [Delete a variable log](/docs/api/rest/reference/contact-center/methods/#operation/deleteVariableLog)

### contact_center_voice_call:master

View sub account's voice call information

**Associated APIs:**

- [List voice call logs](/docs/api/rest/reference/contact-center/ma/#operation/listVoiceCall)

### contact_center_voice_call:read:admin

View voice call information

**Associated APIs:**

- [List voice call logs](/docs/api/rest/reference/contact-center/methods/#operation/listVoiceCall)

## Contacts

### contact:read

View the current user's contacts

**Associated APIs:**

- [Search company contacts](/docs/api/rest/reference/chat/methods/#operation/searchCompanyContacts)

### contact:read:admin

View all users' contacts

**Associated APIs:**

- [Search company contacts](/docs/api/rest/reference/chat/methods/#operation/searchCompanyContacts)
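
Both contact scopes list the same search API, so the request shape does not depend on which one the token holds. A minimal sketch that builds (but does not send) the request, assuming the endpoint is `GET https://api.zoom.us/v2/contacts` with `search_key` and `page_size` query parameters and Bearer authentication. The function name is hypothetical.

```python
from urllib.parse import urlencode
from urllib.request import Request


def search_contacts_request(token: str, keyword: str, page_size: int = 10) -> Request:
    """Hypothetical helper: build a contact search request without sending it."""
    # Assumption: endpoint path and query parameter names; verify in the API reference.
    query = urlencode({"search_key": keyword, "page_size": page_size})
    return Request(
        f"https://api.zoom.us/v2/contacts?{query}",
        # The token needs contact:read or contact:read:admin.
        headers={"Authorization": f"Bearer {token}"},
        method="GET",
    )
```

Pass the result to `urllib.request.urlopen` to send it.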

## Dashboard

### dashboard:master

View sub account's Dashboard data

**Associated APIs:**

- [Get issues of Zoom Rooms](/docs/api/rest/reference/account/ma/#operation/dashboardIssueDetailZoomRoom)
- [List webinars](/docs/api/rest/reference/account/ma/#operation/dashboardWebinars)
- [Get meeting sharing/recording details](/docs/api/rest/reference/account/ma/#operation/dashboardMeetingParticipantShare)
- [Get meeting quality scores](/docs/api/rest/reference/account/ma/#operation/dashboardQuality)
- [List client meeting satisfaction](/docs/api/rest/reference/account/ma/#operation/listMeetingSatisfaction)
- [Get CRC port usage](/docs/api/rest/reference/account/ma/#operation/dashboardCRC)
- [List meeting participants](/docs/api/rest/reference/account/ma/#operation/dashboardMeetingParticipants)
- [Get post meeting feedback](/docs/api/rest/reference/account/ma/#operation/participantFeedback)
- [List meeting participants QoS Summary](/docs/api/rest/reference/qss/ma/#operation/dashboardMeetingParticipantsQOSSummary)
- [Get chat metrics](/docs/api/rest/reference/account/ma/#operation/dashboardChat)
- [Get webinar participant QoS](/docs/api/rest/reference/account/ma/#operation/dashboardWebinarParticipantQOS)
- [Get Zoom Rooms details](/docs/api/rest/reference/account/ma/#operation/dashboardZoomRoom)
- [Get webinar sharing/recording details](/docs/api/rest/reference/account/ma/#operation/dashboardWebinarParticipantShare)
- [Get Zoom meetings client feedback](/docs/api/rest/reference/account/ma/#operation/dashboardClientFeedbackDetail)
- [List the client versions](/docs/api/rest/reference/account/ma/#operation/getClientVersions)
- [Get webinar details](/docs/api/rest/reference/account/ma/#operation/dashboardWebinarDetail)
- [Get webinar participants](/docs/api/rest/reference/account/ma/#operation/dashboardWebinarParticipants)
- [List webinar participant QoS](/docs/api/rest/reference/account/ma/#operation/dashboardWebinarParticipantsQOS)
- [List Zoom meetings client feedback](/docs/api/rest/reference/account/ma/#operation/dashboardClientFeedback)
- [List webinar participants QoS Summary](/docs/api/rest/reference/qss/ma/#operation/dashboardWebinarParticipantsQOSSummary)
- [List Zoom Rooms](/docs/api/rest/reference/account/ma/#operation/dashboardZoomRooms)
- [Get meeting participant QoS](/docs/api/rest/reference/account/ma/#operation/dashboardMeetingParticipantQOS)
- [Get meeting details](/docs/api/rest/reference/account/ma/#operation/dashboardMeetingDetail)
- [Get post webinar feedback](/docs/api/rest/reference/account/ma/#operation/participantWebinarFeedback)
- [Get top 25 issues of Zoom Rooms](/docs/api/rest/reference/account/ma/#operation/dashboardZoomRoomIssue)
- [List meeting participants QoS](/docs/api/rest/reference/account/ma/#operation/dashboardMeetingParticipantsQOS)
- [Get top 25 Zoom Rooms with issues](/docs/api/rest/reference/account/ma/#operation/dashboardIssueZoomRoom)

### dashboard:read:admin

View Dashboard data

**Associated APIs:**

- [Get issues of Zoom Rooms](/docs/api/rest/reference/account/methods/#operation/dashboardIssueDetailZoomRoom)
- [List webinars](/docs/api/rest/reference/account/methods/#operation/dashboardWebinars)
- [Get meeting sharing/recording details](/docs/api/rest/reference/account/methods/#operation/dashboardMeetingParticipantShare)
- [Get meeting quality scores](/docs/api/rest/reference/account/methods/#operation/dashboardQuality)
- [Get webinar participant QoS](/docs/api/rest/reference/account/methods/#operation/dashboardWebinarParticipantQOS)
- [Get chat metrics](/docs/api/rest/reference/account/methods/#operation/dashboardChat)
- [Get top 25 issues of Zoom Rooms](/docs/api/rest/reference/account/methods/#operation/dashboardZoomRoomIssue)
- [Get meeting participant QoS](/docs/api/rest/reference/account/methods/#operation/dashboardMeetingParticipantQOS)
- [List Zoom Rooms](/docs/api/rest/reference/account/methods/#operation/dashboardZoomRooms)
- [List meeting participants QoS Summary](/docs/api/rest/reference/qss/methods/#operation/dashboardMeetingParticipantsQOSSummary)
- [List meeting participants](/docs/api/rest/reference/account/methods/#operation/dashboardMeetingParticipants)
- [Get CRC port usage](/docs/api/rest/reference/account/methods/#operation/dashboardCRC)
- [List webinar participant QoS](/docs/api/rest/reference/account/methods/#operation/dashboardWebinarParticipantsQOS)
- [List Zoom meetings client feedback](/docs/api/rest/reference/account/methods/#operation/dashboardClientFeedback)
- [List webinar participants QoS Summary](/docs/api/rest/reference/qss/methods/#operation/dashboardWebinarParticipantsQOSSummary)
- [List the client versions](/docs/api/rest/reference/account/methods/#operation/getClientVersions)
- [Get webinar details](/docs/api/rest/reference/account/methods/#operation/dashboardWebinarDetail)
- [Get webinar participants](/docs/api/rest/reference/account/methods/#operation/dashboardWebinarParticipants)
- [List meetings](/docs/api/rest/reference/account/methods/#operation/dashboardMeetings)
- [Get post webinar feedback](/docs/api/rest/reference/account/methods/#operation/participantWebinarFeedback)
- [Get meeting details](/docs/api/rest/reference/account/methods/#operation/dashboardMeetingDetail)
- [Get Zoom Rooms details](/docs/api/rest/reference/account/methods/#operation/dashboardZoomRoom)
- [Get webinar sharing/recording details](/docs/api/rest/reference/account/methods/#operation/dashboardWebinarParticipantShare)
- [Get Zoom meetings client feedback](/docs/api/rest/reference/account/methods/#operation/dashboardClientFeedbackDetail)
- [List meeting participants QoS](/docs/api/rest/reference/account/methods/#operation/dashboardMeetingParticipantsQOS)
- [Get top 25 Zoom Rooms with issues](/docs/api/rest/reference/account/methods/#operation/dashboardIssueZoomRoom)
- [Get post meeting feedback](/docs/api/rest/reference/account/methods/#operation/participantFeedback)
- [List client meeting satisfaction](/docs/api/rest/reference/account/methods/#operation/listMeetingSatisfaction)

### dashboard_crc:read:admin

View all users' CRC usage statistics

**Associated APIs:**

- [Get CRC port usage](/docs/api/rest/reference/account/methods/#operation/dashboardCRC)

### dashboard_home:read:admin

View an overview of usage statistics for Meetings and Zoom Rooms

**Associated APIs:**

- [Get issues of Zoom Rooms](/docs/api/rest/reference/account/methods/#operation/dashboardIssueDetailZoomRoom)
- [Get top 25 Zoom Rooms with issues](/docs/api/rest/reference/account/methods/#operation/dashboardIssueZoomRoom)
- [List client meeting satisfaction](/docs/api/rest/reference/account/methods/#operation/listMeetingSatisfaction)
- [List Zoom meetings client feedback](/docs/api/rest/reference/account/methods/#operation/dashboardClientFeedback)
- [Get Zoom meetings client feedback](/docs/api/rest/reference/account/methods/#operation/dashboardClientFeedbackDetail)
- [Get meeting quality scores](/docs/api/rest/reference/account/methods/#operation/dashboardQuality)
- [List the client versions](/docs/api/rest/reference/account/methods/#operation/getClientVersions)

### dashboard_im:read:admin

View all users' usage statistics for Team Chat messages and message types

**Associated APIs:**

- [Get chat metrics](/docs/api/rest/reference/account/methods/#operation/dashboardChat)

### dashboard_meetings:read:admin

View all users' meeting information on the Dashboard

**Associated APIs:**

- [List meeting participants QoS Summary](/docs/api/rest/reference/qss/methods/#operation/dashboardMeetingParticipantsQOSSummary)
- [List meeting participants QoS](/docs/api/rest/reference/account/methods/#operation/dashboardMeetingParticipantsQOS)
- [List meeting participants](/docs/api/rest/reference/account/methods/#operation/dashboardMeetingParticipants)
- [Get post meeting feedback](/docs/api/rest/reference/account/methods/#operation/participantFeedback)
- [Get meeting sharing/recording details](/docs/api/rest/reference/account/methods/#operation/dashboardMeetingParticipantShare)
- [List meetings](/docs/api/rest/reference/account/methods/#operation/dashboardMeetings)
- [Get meeting details](/docs/api/rest/reference/account/methods/#operation/dashboardMeetingDetail)
- [Get meeting participant QoS](/docs/api/rest/reference/account/methods/#operation/dashboardMeetingParticipantQOS)

### dashboard_webinars:read:admin

View all users' webinar information on the Dashboard

**Associated APIs:**

- [Get webinar participants](/docs/api/rest/reference/account/methods/#operation/dashboardWebinarParticipants)
- [Get webinar sharing/recording details](/docs/api/rest/reference/account/methods/#operation/dashboardWebinarParticipantShare)
- [List webinars](/docs/api/rest/reference/account/methods/#operation/dashboardWebinars)
- [List webinar participant QoS](/docs/api/rest/reference/account/methods/#operation/dashboardWebinarParticipantsQOS)
- [Get webinar participant QoS](/docs/api/rest/reference/account/methods/#operation/dashboardWebinarParticipantQOS)
- [Get post webinar feedback](/docs/api/rest/reference/account/methods/#operation/participantWebinarFeedback)
- [List webinar participants QoS Summary](/docs/api/rest/reference/qss/methods/#operation/dashboardWebinarParticipantsQOSSummary)
- [Get webinar details](/docs/api/rest/reference/account/methods/#operation/dashboardWebinarDetail)

### dashboard_zr:read:admin

View all users' Zoom Room usage statistics and information

**Associated APIs:**

- [Get Zoom Rooms details](/docs/api/rest/reference/account/methods/#operation/dashboardZoomRoom)
- [List Zoom Rooms](/docs/api/rest/reference/account/methods/#operation/dashboardZoomRooms)
- [Get top 25 issues of Zoom Rooms](/docs/api/rest/reference/account/methods/#operation/dashboardZoomRoomIssue)
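
Each API listed under `dashboard:read:admin` also appears under exactly one narrower `dashboard_*:read:admin` scope, so an app can request only the areas it reads. A sketch of that lookup using a subset of the operation IDs above; `narrowest_scopes` is a hypothetical helper, and it assumes the lists in this reference are still current.

```python
from typing import Iterable, List

# Subset of operation IDs mapped to the narrower scope that lists them.
NARROW_SCOPE = {
    "dashboardCRC": "dashboard_crc:read:admin",
    "dashboardChat": "dashboard_im:read:admin",
    "dashboardMeetings": "dashboard_meetings:read:admin",
    "dashboardMeetingDetail": "dashboard_meetings:read:admin",
    "dashboardWebinars": "dashboard_webinars:read:admin",
    "dashboardZoomRooms": "dashboard_zr:read:admin",
    # Similar names, different scopes.
    "dashboardZoomRoomIssue": "dashboard_zr:read:admin",
    "dashboardIssueZoomRoom": "dashboard_home:read:admin",
}


def narrowest_scopes(operations: Iterable[str]) -> List[str]:
    """Hypothetical helper: deduplicated, sorted scopes covering the operations."""
    # An unmapped operation raises KeyError instead of silently widening access.
    return sorted({NARROW_SCOPE[op] for op in operations})
```

Note that "Get top 25 issues of Zoom Rooms" and "Get top 25 Zoom Rooms with issues" fall under different narrow scopes.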

## Device

### device:read:admin

Manage device

**Associated APIs:**

- [Get Zoom Phone Appliance settings by user ID](/docs/api/rest/reference/zoom-api/methods/#operation/GetZpaDeviceListProfileSettingOfaUser)
- [Get device detail](/docs/api/rest/reference/zoom-api/methods/#operation/getDevice)
- [Get ZPA version info](/docs/api/rest/reference/zoom-api/methods/#operation/GetZpaVersioninfo)
- [Get ZDM group info](/docs/api/rest/reference/zoom-api/methods/#operation/Getzdmgroupinfo)
- [List devices](/docs/api/rest/reference/zoom-api/methods/#operation/listDevices)

### device:write:admin

View and manage devices

**Associated APIs:**

- [Get device detail](/docs/api/rest/reference/zoom-api/methods/#operation/getDevice)
- [Assign a device to a user or common area](/docs/api/rest/reference/zoom-api/methods/#operation/Assigndevicetoauser/commonarea)
- [List devices](/docs/api/rest/reference/zoom-api/methods/#operation/listDevices)
- [Delete device](/docs/api/rest/reference/zoom-api/methods/#operation/deleteDevice)
- [Add new device](/docs/api/rest/reference/zoom-api/methods/#operation/addDevice)
- [Assign a device to a group](/docs/api/rest/reference/zoom-api/methods/#operation/assginGroup)
- [Change device](/docs/api/rest/reference/zoom-api/methods/#operation/updateDevice)
- [Upgrade ZPA firmware or app](/docs/api/rest/reference/zoom-api/methods/#operation/UpgradeZpas/app)
- [Delete ZPA device by vendor and MAC address](/docs/api/rest/reference/zoom-api/methods/#operation/DeleteZpaDeviceByVendorAndMacAddress)
- [Change device association](/docs/api/rest/reference/zoom-api/methods/#operation/changeDeviceAssociation)

## Devices (H.323)

### h323:master

View and manage sub account's H.323 devices

**Associated APIs:**

- [Delete an H.323/SIP device](/docs/api/rest/reference/zoom-api/ma/#operation/deviceDelete)
- [Update an H.323/SIP device](/docs/api/rest/reference/zoom-api/ma/#operation/deviceUpdate)
- [List all H.323/SIP devices](/docs/api/rest/reference/zoom-api/ma/#operation/deviceList)
- [Create an H.323/SIP device](/docs/api/rest/reference/zoom-api/ma/#operation/deviceCreate)

### h323:read:admin

View all users' H.323 devices

**Associated APIs:**

- [List all H.323/SIP devices](/docs/api/rest/reference/zoom-api/methods/#operation/deviceList)

### h323:write:admin

View and manage all users' H.323 devices

**Associated APIs:**

- [Update an H.323/SIP device](/docs/api/rest/reference/zoom-api/methods/#operation/deviceUpdate)
- [Delete an H.323/SIP device](/docs/api/rest/reference/zoom-api/methods/#operation/deviceDelete)
- [Create an H.323/SIP device](/docs/api/rest/reference/zoom-api/methods/#operation/deviceCreate)
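
The list API (`deviceList`) appears under `h323:read:admin` but not under `h323:write:admin`, so a job that reads devices and then changes them may need both scopes. A sketch of planning such a sync, assuming devices are simplified to a name-to-IP mapping; that shape and both helper functions are hypothetical.

```python
from typing import Dict, List, Set, Tuple

# Operation ID -> scope that lists it in this reference.
H323_SCOPES = {
    "deviceList": "h323:read:admin",
    "deviceCreate": "h323:write:admin",
    "deviceUpdate": "h323:write:admin",
    "deviceDelete": "h323:write:admin",
}


def plan_sync(existing: Dict[str, str], desired: Dict[str, str]) -> List[Tuple[str, str]]:
    """Hypothetical helper: (operation, device name) pairs that reach `desired`."""
    # Assumption: both arguments map a device name to its IP address.
    plan = []
    for name, ip in desired.items():
        if name not in existing:
            plan.append(("deviceCreate", name))
        elif existing[name] != ip:
            plan.append(("deviceUpdate", name))
    plan += [("deviceDelete", name) for name in existing if name not in desired]
    return plan


def required_scopes(plan: List[Tuple[str, str]]) -> Set[str]:
    """Hypothetical helper: scopes for the plan plus the initial listing call."""
    return {H323_SCOPES["deviceList"]} | {H323_SCOPES[op] for op, _ in plan}
```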

## Docs

### docs:delete

Delete a file

**Associated APIs:**

- [Delete a file](/docs/api/rest/reference/Docs/methods/#operation/DeleteFile)

### docs:delete:admin

Delete a file

**Associated APIs:**

- [Delete a file](/docs/api/rest/reference/Docs/methods/#operation/DeleteFile)

### docs:read:admin

Get basic information about a file

**Associated APIs:**

- [List all children of a file](/docs/api/rest/reference/Docs/methods/#operation/ListAllChildren)
- [Get metadata of a file](/docs/api/rest/reference/Docs/methods/#operation/QueryFileMetadata)

### docs:write:admin

Edit basic information about a file

**Associated APIs:**

- [Create a new file](/docs/api/rest/reference/Docs/methods/#operation/CreateDoc)
- [Modify metadata of a file](/docs/api/rest/reference/Docs/methods/#operation/ModifyMetadata)

### docs_file_uploads:write

Create a file upload

**Associated APIs:**

- [Create file upload for docs import or attachments](/docs/api/rest/reference/Docs/methods/#operation/Uploadfilefordocsimportorattachments)

### docs_file_uploads:write:admin

Create a file upload

**Associated APIs:**

- [Create file upload for docs import or attachments](/docs/api/rest/reference/Docs/methods/#operation/Uploadfilefordocsimportorattachments)

### docs_import:read

Get import task status

**Associated APIs:**

- [Get file import status](/docs/api/rest/reference/Docs/methods/#operation/Getdocsfileimportstatus)

### docs_import:read:admin

Get import task status

**Associated APIs:**

- [Get file import status](/docs/api/rest/reference/Docs/methods/#operation/Getdocsfileimportstatus)

### docs_import:write

Create a new file by import

**Associated APIs:**

- [Create a new file by import](/docs/api/rest/reference/Docs/methods/#operation/Createanewfilebyimport)

### docs_import:write:admin

Create a new file by import

**Associated APIs:**

- [Create a new file by import](/docs/api/rest/reference/Docs/methods/#operation/Createanewfilebyimport)

## Group

### group:master

View and manage sub account's groups

**Associated APIs:**

- [Get locked settings](/docs/api/rest/reference/user/ma/#operation/getGroupLockSettings)
- [Get a group's webinar registration settings](/docs/api/rest/reference/user/ma/#operation/groupSettingsRegistration)
- [Update a group's webinar registration settings](/docs/api/rest/reference/user/ma/#operation/groupSettingsRegistrationUpdate)
- [Update locked settings](/docs/api/rest/reference/user/ma/#operation/groupLockedSettings)
- [List group members](/docs/api/rest/reference/user/ma/#operation/groupMembers)
- [Upload Virtual Background files](/docs/api/rest/reference/user/ma/#operation/uploadGroupVB)
- [Delete a group admin](/docs/api/rest/reference/user/ma/#operation/groupAdminsDelete)
- [Get a group](/docs/api/rest/reference/user/ma/#operation/group)
- [Get a group's settings](/docs/api/rest/reference/user/ma/#operation/getGroupSettings)
- [List group channels](/docs/api/rest/reference/user/ma/#operation/groupChannels)
- [Update a group member](/docs/api/rest/reference/user/ma/#operation/updateAGroupMember)
- [List groups](/docs/api/rest/reference/user/ma/#operation/groups)
- [Create a group](/docs/api/rest/reference/user/ma/#operation/groupCreate)
- [List group admins](/docs/api/rest/reference/user/ma/#operation/groupAdmins)
- [Update a group's settings](/docs/api/rest/reference/user/ma/#operation/updateGroupSettings)
- [Add group members](/docs/api/rest/reference/user/ma/#operation/groupMembersCreate)
- [Delete Virtual Background files](/docs/api/rest/reference/user/ma/#operation/delGroupVB)
- [Add group admins](/docs/api/rest/reference/user/ma/#operation/groupAdminsCreate)
- [Delete a group member](/docs/api/rest/reference/user/ma/#operation/groupMembersDelete)
- [Delete a group](/docs/api/rest/reference/user/ma/#operation/groupDelete)
- [Update a group](/docs/api/rest/reference/user/ma/#operation/groupUpdate)

### group:read:admin

View groups

**Associated APIs:**

- [List group members](/docs/api/rest/reference/user/methods/#operation/groupMembers)
- [List groups](/docs/api/rest/reference/user/methods/#operation/groups)
- [List group admins](/docs/api/rest/reference/user/methods/#operation/groupAdmins)
- [Get a group's webinar registration settings](/docs/api/rest/reference/user/methods/#operation/groupSettingsRegistration)
- [List group channels](/docs/api/rest/reference/user/methods/#operation/groupChannels)
- [Get locked settings](/docs/api/rest/reference/user/methods/#operation/getGroupLockSettings)
- [Get a group's settings](/docs/api/rest/reference/user/methods/#operation/getGroupSettings)
- [Get a group](/docs/api/rest/reference/user/methods/#operation/group)

### group:write:admin

View and manage groups

**Associated APIs:**

- [Get a group](/docs/api/rest/reference/user/methods/#operation/group)
- [Update a group](/docs/api/rest/reference/user/methods/#operation/groupUpdate)
- [List group members](/docs/api/rest/reference/user/methods/#operation/groupMembers)
- [Update a group's webinar registration settings](/docs/api/rest/reference/user/methods/#operation/groupSettingsRegistrationUpdate)
- [Add group members](/docs/api/rest/reference/user/methods/#operation/groupMembersCreate)
- [Delete a group admin](/docs/api/rest/reference/user/methods/#operation/groupAdminsDelete)
- [Get locked settings](/docs/api/rest/reference/user/methods/#operation/getGroupLockSettings)
- [List group admins](/docs/api/rest/reference/user/methods/#operation/groupAdmins)
- [Create a group](/docs/api/rest/reference/user/methods/#operation/groupCreate)
- [Update a group's settings](/docs/api/rest/reference/user/methods/#operation/updateGroupSettings)
- [List groups](/docs/api/rest/reference/user/methods/#operation/groups)
- [Get a group's settings](/docs/api/rest/reference/user/methods/#operation/getGroupSettings)
- [Delete a group](/docs/api/rest/reference/user/methods/#operation/groupDelete)
- [Delete Virtual Background files](/docs/api/rest/reference/user/methods/#operation/delGroupVB)
- [Add group admins](/docs/api/rest/reference/user/methods/#operation/groupAdminsCreate)
- [Upload Virtual Background files](/docs/api/rest/reference/user/methods/#operation/uploadGroupVB)
- [Get a group's webinar registration settings](/docs/api/rest/reference/user/methods/#operation/groupSettingsRegistration)
- [Delete a group member](/docs/api/rest/reference/user/methods/#operation/groupMembersDelete)
- [List group channels](/docs/api/rest/reference/user/methods/#operation/groupChannels)
- [Update a group member](/docs/api/rest/reference/user/methods/#operation/updateAGroupMember)
- [Update locked settings](/docs/api/rest/reference/user/methods/#operation/groupLockedSettings)
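
As a rough illustration of a call that `group:write:admin` covers, the sketch below builds (but does not send) an "Add group members" request. The base URL, the `/groups/{groupId}/members` path, and the `members` body shape are assumptions to confirm against the linked reference. The helper name and sample values are hypothetical.

```python
import json
import urllib.request
from urllib.parse import quote

API_BASE = "https://api.zoom.us/v2"  # Assumption: REST base URL


def build_add_members_request(token, group_id, emails):
    """Hypothetical helper: prepare a POST that adds users to a group by email."""
    # Assumption: the body is {"members": [{"email": ...}, ...]}
    body = json.dumps({"members": [{"email": e} for e in emails]}).encode("utf-8")
    return urllib.request.Request(
        f"{API_BASE}/groups/{quote(group_id, safe='')}/members",  # Assumed path
        data=body,
        headers={
            "Authorization": f"Bearer {token}",  # Token granted group:write:admin
            "Content-Type": "application/json",
        },
        method="POST",
    )


# Placeholder token, group ID, and address
req = build_add_members_request("ACCESS_TOKEN", "GROUP_ID", ["jane@example.com"])
print(req.get_method(), req.full_url)
```

Passing `req` to `urllib.request.urlopen` would send it.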

## IM Group

### contact_group:read:admin

View all contact group information

**Associated APIs:**

- [List contact groups](/docs/api/rest/reference/user/methods/#operation/contactGroups)
- [List contact group members](/docs/api/rest/reference/user/methods/#operation/contactGroupMembers)

### contact_group:write:admin

Manage all contact group information

**Associated APIs:**

- [Add contact group members](/docs/api/rest/reference/user/methods/#operation/contactGroupMemberAdd)
- [Remove members in a contact group](/docs/api/rest/reference/user/methods/#operation/contactGroupMemberRemove)
- [Get a contact group](/docs/api/rest/reference/user/methods/#operation/contactGroup)
- [Update a contact group](/docs/api/rest/reference/user/methods/#operation/contactGroupUpdate)
- [Delete a contact group](/docs/api/rest/reference/user/methods/#operation/contactGroupDelete)
- [Create a contact group](/docs/api/rest/reference/user/methods/#operation/contactGroupCreate)
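
In these lists, "Get a contact group" appears only under `contact_group:write:admin`, even though it is a read operation. A minimal reverse lookup makes cases like this easy to spot. The operation IDs come from the link anchors above, and the `scopes_for` helper is hypothetical.

```python
# Scope -> operation IDs, copied from the link anchors in this reference
SCOPE_OPERATIONS = {
    "contact_group:read:admin": {"contactGroups", "contactGroupMembers"},
    "contact_group:write:admin": {
        "contactGroupMemberAdd",
        "contactGroupMemberRemove",
        "contactGroup",
        "contactGroupUpdate",
        "contactGroupDelete",
        "contactGroupCreate",
    },
}


def scopes_for(operation):
    """Hypothetical helper: return every scope whose list contains the operation."""
    return sorted(s for s, ops in SCOPE_OPERATIONS.items() if operation in ops)


print(scopes_for("contactGroup"))   # ['contact_group:write:admin']
print(scopes_for("contactGroups"))  # ['contact_group:read:admin']
```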

### imgroup:master

View and manage sub accounts' Zoom Team Chat Groups

**Associated APIs:**

- [Retrieve an IM directory group](/docs/api/rest/reference/chat/ma/#operation/imGroup)
- [List IM directory groups](/docs/api/rest/reference/chat/ma/#operation/imGroups)
- [Add IM directory group members](/docs/api/rest/reference/chat/ma/#operation/imGroupMembersCreate)
- [Delete an IM directory group](/docs/api/rest/reference/chat/ma/#operation/imGroupDelete)
- [Update an IM directory group](/docs/api/rest/reference/chat/ma/#operation/imGroupUpdate)
- [Delete an IM directory group member](/docs/api/rest/reference/chat/ma/#operation/imGroupMembersDelete)
- [List IM directory group members](/docs/api/rest/reference/chat/ma/#operation/imGroupMembers)
- [Create an IM directory group](/docs/api/rest/reference/chat/ma/#operation/imGroupCreate)

### imgroup:read:admin

View Zoom Team Chat Group information

**Associated APIs:**

- [List IM directory group members](/docs/api/rest/reference/chat/methods/#operation/imGroupMembers)
- [List IM directory groups](/docs/api/rest/reference/chat/methods/#operation/imGroups)
- [Retrieve an IM directory group](/docs/api/rest/reference/chat/methods/#operation/imGroup)

### imgroup:write:admin

View and manage Zoom Team Chat Groups

**Associated APIs:**

- [Delete an IM directory group](/docs/api/rest/reference/chat/methods/#operation/imGroupDelete)
- [Create an IM directory group](/docs/api/rest/reference/chat/methods/#operation/imGroupCreate)
- [Update an IM directory group](/docs/api/rest/reference/chat/methods/#operation/imGroupUpdate)
- [List IM directory group members](/docs/api/rest/reference/chat/methods/#operation/imGroupMembers)
- [List IM directory groups](/docs/api/rest/reference/chat/methods/#operation/imGroups)
- [Retrieve an IM directory group](/docs/api/rest/reference/chat/methods/#operation/imGroup)
- [Add IM directory group members](/docs/api/rest/reference/chat/methods/#operation/imGroupMembersCreate)
- [Delete an IM directory group member](/docs/api/rest/reference/chat/methods/#operation/imGroupMembersDelete)
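
"List IM directory groups" appears under all three `imgroup` scopes, but the `imgroup:master` entry links to the `ma` reference for sub accounts. The sketch below picks a URL from the granted scopes. The base URL, the `/im/groups` path, and the `/accounts/{accountId}` prefix for sub account calls are assumptions, and the helper is hypothetical.

```python
from urllib.parse import quote

API_BASE = "https://api.zoom.us/v2"  # Assumption: REST base URL


def im_groups_url(granted, sub_account_id=None):
    """Hypothetical helper: choose the 'List IM directory groups' URL."""
    if sub_account_id is not None:
        # Acting on a sub account calls for the master scope
        if "imgroup:master" not in granted:
            raise PermissionError("imgroup:master is required for sub accounts")
        # Assumption: master calls prefix the path with /accounts/{accountId}
        return f"{API_BASE}/accounts/{quote(sub_account_id, safe='')}/im/groups"
    # Either admin scope lists this operation for the app's own account
    if granted.isdisjoint({"imgroup:read:admin", "imgroup:write:admin"}):
        raise PermissionError("an imgroup admin scope is required")
    return f"{API_BASE}/im/groups"  # Assumed path


print(im_groups_url({"imgroup:read:admin"}))
print(im_groups_url({"imgroup:master"}, "SUB_ACCOUNT_ID"))
```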

## Integration Healthcare

### clinical_note:read:admin

Read Clinical Notes

### clinical_note:update:admin

Update Clinical Notes

## Mail

### mail:read

Read the user's own mailbox content

**Associated APIs:**

- [Get the specified attachment for an email](/docs/api/rest/reference/zoom-mail/methods/#operation/get_email_attachment)
- [List labels in the mailbox](/docs/api/rest/reference/zoom-mail/methods/#operation/list_labels_in_mailbox)
- [Get the specified email thread](/docs/api/rest/reference/zoom-mail/methods/#operation/get_email_thread)
- [Get the mailbox profile](/docs/api/rest/reference/zoom-mail/methods/#operation/get_mailbox_profile)
- [List email threads from the mailbox](/docs/api/rest/reference/zoom-mail/methods/#operation/list_email_threads)
- [Get the specified draft email](/docs/api/rest/reference/zoom-mail/methods/#operation/get_draft_email)
- [List delegates on the mailbox](/docs/api/rest/reference/zoom-mail/methods/#operation/list_mailbox_delegates)
- [Get the specified email](/docs/api/rest/reference/zoom-mail/methods/#operation/get_email)
- [List history of events for mailbox](/docs/api/rest/reference/zoom-mail/methods/#operation/list_mailbox_history)
- [List email filters](/docs/api/rest/reference/zoom-mail/methods/#operation/list_email_filters)
- [Get the specified email filter](/docs/api/rest/reference/zoom-mail/methods/#operation/get_email_filter)
- [Get the specified delegate on the mailbox](/docs/api/rest/reference/zoom-mail/methods/#operation/get_mailbox_delegate)
- [Get mailbox vacation response setting](/docs/api/rest/reference/zoom-mail/methods/#operation/get_mail_vacation_response_setting)
- [List emails from draft folder](/docs/api/rest/reference/zoom-mail/methods/#operation/list_draft_emails)
- [Get the specified label in mailbox](/docs/api/rest/reference/zoom-mail/methods/#operation/get_label_in_mailbox)
- [List emails from the mailbox](/docs/api/rest/reference/zoom-mail/methods/#operation/list_emails)

### mail:read:admin

Read the content of all mailboxes in the account, along with account-level settings

**Associated APIs:**

- [Get the mailbox profile](/docs/api/rest/reference/zoom-mail/methods/#operation/get_mailbox_profile)
- [Get the specified attachment for an email](/docs/api/rest/reference/zoom-mail/methods/#operation/get_email_attachment)
- [Get the specified email filter](/docs/api/rest/reference/zoom-mail/methods/#operation/get_email_filter)
- [Get the specified email](/docs/api/rest/reference/zoom-mail/methods/#operation/get_email)
- [Get the specified draft email](/docs/api/rest/reference/zoom-mail/methods/#operation/get_draft_email)
- [Get mailbox vacation response setting](/docs/api/rest/reference/zoom-mail/methods/#operation/get_mail_vacation_response_setting)
- [Get the specified label in mailbox](/docs/api/rest/reference/zoom-mail/methods/#operation/get_label_in_mailbox)
- [List emails from draft folder](/docs/api/rest/reference/zoom-mail/methods/#operation/list_draft_emails)
- [Get the specified delegate on the mailbox](/docs/api/rest/reference/zoom-mail/methods/#operation/get_mailbox_delegate)
- [List emails from the mailbox](/docs/api/rest/reference/zoom-mail/methods/#operation/list_emails)
- [List labels in the mailbox](/docs/api/rest/reference/zoom-mail/methods/#operation/list_labels_in_mailbox)
- [Get the specified email thread](/docs/api/rest/reference/zoom-mail/methods/#operation/get_email_thread)
- [List history of events for mailbox](/docs/api/rest/reference/zoom-mail/methods/#operation/list_mailbox_history)
- [List email filters](/docs/api/rest/reference/zoom-mail/methods/#operation/list_email_filters)
- [List email threads from the mailbox](/docs/api/rest/reference/zoom-mail/methods/#operation/list_email_threads)
- [List delegates on the mailbox](/docs/api/rest/reference/zoom-mail/methods/#operation/list_mailbox_delegates)

### mail:write

Read and write the user's own mailbox content

**Associated APIs:**

- [Delete an existing email thread](/docs/api/rest/reference/zoom-mail/methods/#operation/delete_email_thread)
- [Create a new draft email](/docs/api/rest/reference/zoom-mail/methods/#operation/create_draft_email)
- [Create a new email](/docs/api/rest/reference/zoom-mail/methods/#operation/create_email)
- [Delete an existing label from mailbox](/docs/api/rest/reference/zoom-mail/methods/#operation/delete_label_from_mailbox)
- [Grant a new delegate access on the mailbox](/docs/api/rest/reference/zoom-mail/methods/#operation/grant_mailbox_delegate)
- [Send out a draft email](/docs/api/rest/reference/zoom-mail/methods/#operation/send_draft_email)
- [Update mailbox vacation response setting](/docs/api/rest/reference/zoom-mail/methods/#operation/update_mailbox_vacation_response_setting)
- [Batch modify the specified emails](/docs/api/rest/reference/zoom-mail/methods/#operation/batch_modify_emails)
- [Delete an existing draft email](/docs/api/rest/reference/zoom-mail/methods/#operation/delete_draft_email)
- [Revoke an existing delegate access from the mailbox](/docs/api/rest/reference/zoom-mail/methods/#operation/revoke_mailbox_delegate)
- [Update the specified draft email](/docs/api/rest/reference/zoom-mail/methods/#operation/update_draft_email)
- [Create a new label in mailbox](/docs/api/rest/reference/zoom-mail/methods/#operation/create_label_in_mailbox)
- [Patch the specified label in mailbox](/docs/api/rest/reference/zoom-mail/methods/#operation/patch_label_in_mailbox)
- [Send out an email](/docs/api/rest/reference/zoom-mail/methods/#operation/send_email)
- [Move the specified thread out of TRASH folder](/docs/api/rest/reference/zoom-mail/methods/#operation/untrash_email_thread)
- [Delete an existing email](/docs/api/rest/reference/zoom-mail/methods/#operation/delete_email)
- [Move the specified thread to TRASH folder](/docs/api/rest/reference/zoom-mail/methods/#operation/trash_email_thread)
- [Update the specified label in mailbox](/docs/api/rest/reference/zoom-mail/methods/#operation/update_label_in_mailbox)
- [Update the specified email](/docs/api/rest/reference/zoom-mail/methods/#operation/update_email)
- [Update the specified thread](/docs/api/rest/reference/zoom-mail/methods/#operation/update_email_thread)
- [Batch delete the specified emails](/docs/api/rest/reference/zoom-mail/methods/#operation/batch_delete_emails)
- [Move the specified email to TRASH folder](/docs/api/rest/reference/zoom-mail/methods/#operation/trash_email)
- [Move the specified email out of TRASH folder](/docs/api/rest/reference/zoom-mail/methods/#operation/untrash_email)
- [Create an email filter](/docs/api/rest/reference/zoom-mail/methods/#operation/create_email_filter)
- [Delete the specified email filter](/docs/api/rest/reference/zoom-mail/methods/#operation/delete_email_filter)

### mail:write:admin

Read and write the content of all mailboxes in the account, along with account-level settings

**Associated APIs:**

- [Update mailbox vacation response setting](/docs/api/rest/reference/zoom-mail/methods/#operation/update_mailbox_vacation_response_setting)
- [Delete an existing label from mailbox](/docs/api/rest/reference/zoom-mail/methods/#operation/delete_label_from_mailbox)
- [Move the specified thread to TRASH folder](/docs/api/rest/reference/zoom-mail/methods/#operation/trash_email_thread)
- [Update the specified thread](/docs/api/rest/reference/zoom-mail/methods/#operation/update_email_thread)
- [Revoke an existing delegate access from the mailbox](/docs/api/rest/reference/zoom-mail/methods/#operation/revoke_mailbox_delegate)
- [Move the specified email out of TRASH folder](/docs/api/rest/reference/zoom-mail/methods/#operation/untrash_email)
- [Delete an existing email thread](/docs/api/rest/reference/zoom-mail/methods/#operation/delete_email_thread)
- [Batch modify the specified emails](/docs/api/rest/reference/zoom-mail/methods/#operation/batch_modify_emails)
- [Create a new draft email](/docs/api/rest/reference/zoom-mail/methods/#operation/create_draft_email)
- [Update the specified draft email](/docs/api/rest/reference/zoom-mail/methods/#operation/update_draft_email)
- [Patch the specified label in mailbox](/docs/api/rest/reference/zoom-mail/methods/#operation/patch_label_in_mailbox)
- [Move the specified email to TRASH folder](/docs/api/rest/reference/zoom-mail/methods/#operation/trash_email)
- [Update the specified label in mailbox](/docs/api/rest/reference/zoom-mail/methods/#operation/update_label_in_mailbox)
- [Delete an existing draft email](/docs/api/rest/reference/zoom-mail/methods/#operation/delete_draft_email)
- [Send out a draft email](/docs/api/rest/reference/zoom-mail/methods/#operation/send_draft_email)
- [Update the specified email](/docs/api/rest/reference/zoom-mail/methods/#operation/update_email)
- [Send out an email](/docs/api/rest/reference/zoom-mail/methods/#operation/send_email)
- [Create a new email](/docs/api/rest/reference/zoom-mail/methods/#operation/create_email)
- [Create an email filter](/docs/api/rest/reference/zoom-mail/methods/#operation/create_email_filter)
- [Move the specified thread out of TRASH folder](/docs/api/rest/reference/zoom-mail/methods/#operation/untrash_email_thread)
- [Delete an existing email](/docs/api/rest/reference/zoom-mail/methods/#operation/delete_email)
- [Delete the specified email filter](/docs/api/rest/reference/zoom-mail/methods/#operation/delete_email_filter)
- [Create a new label in mailbox](/docs/api/rest/reference/zoom-mail/methods/#operation/create_label_in_mailbox)
- [Grant a new delegate access on the mailbox](/docs/api/rest/reference/zoom-mail/methods/#operation/grant_mailbox_delegate)
- [Batch delete the specified emails](/docs/api/rest/reference/zoom-mail/methods/#operation/batch_delete_emails)
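
The `mail:write` scopes are described as "read and write", yet their lists name no get or list operations. The sketch below takes the lists at face value and reports which operations no granted scope lists. It assumes the token response carries a space-delimited `scope` string, as in OAuth 2.0. Only a few operation IDs from the lists above are included, and the helper is hypothetical.

```python
READ_SCOPES = {"mail:read", "mail:read:admin"}
WRITE_SCOPES = {"mail:write", "mail:write:admin"}

# Operation ID -> scopes that list it (a small subset of this reference).
ACCEPTED = {
    "list_emails": READ_SCOPES,
    "get_email": READ_SCOPES,
    "send_email": WRITE_SCOPES,
    "trash_email": WRITE_SCOPES,
}


def uncovered_operations(scope_string, operations):
    """Hypothetical helper: operations that no granted scope lists."""
    granted = set(scope_string.split())  # Assumption: space-delimited scopes
    return [op for op in operations if granted.isdisjoint(ACCEPTED[op])]


needed = ["list_emails", "send_email"]
print(uncovered_operations("mail:write", needed))            # ['list_emails']
print(uncovered_operations("mail:read mail:write", needed))  # []
```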

## Marketplace

### marketplace_app:master

View and manage sub accounts' marketplace app info

**Associated APIs:**

- [Create apps](/docs/api/rest/reference/marketplace/ma/#operation/CreateApps)

### marketplace_app:read

View your marketplace app information

**Associated APIs:**

- [Get information about an app](/docs/api/rest/reference/marketplace/methods/#operation/getAppInfo)
- [Get a user's app requests](/docs/api/rest/reference/marketplace/methods/#operation/getUserAppRequests)
- [Validate an app manifest](/docs/api/rest/reference/marketplace/methods/#operation/validatingManifest)
- [Export an app manifest from an existing app](/docs/api/rest/reference/marketplace/methods/#operation/getAppManifest)
- [Get webhook logs](/docs/api/rest/reference/marketplace/methods/#operation/getWebhookLogs)

### marketplace_app:read:admin

View marketplace app information for the account

**Associated APIs:**

- [Export an app manifest from an existing app](/docs/api/rest/reference/marketplace/methods/#operation/getAppManifest)
- [Get a user's app requests](/docs/api/rest/reference/marketplace/methods/#operation/getUserAppRequests)
- [Get an app's user requests](/docs/api/rest/reference/marketplace/methods/#operation/getAppUserRequests)
- [Get webhook logs](/docs/api/rest/reference/marketplace/methods/#operation/getWebhookLogs)
- [Validate an app manifest](/docs/api/rest/reference/marketplace/methods/#operation/validatingManifest)
- [Get information about an app](/docs/api/rest/reference/marketplace/methods/#operation/getAppInfo)
- [List apps](/docs/api/rest/reference/marketplace/methods/#operation/ListApps)

### marketplace_app:write

Edit marketplace apps

**Associated APIs:**

- [Delete an app](/docs/api/rest/reference/marketplace/methods/#operation/deleteApp)
- [Create apps](/docs/api/rest/reference/marketplace/methods/#operation/CreateApps)
- [Update an app by manifest](/docs/api/rest/reference/marketplace/methods/#operation/updateAppByManifest)

### marketplace_app:write:admin

View and manage marketplace app information for the account

**Associated APIs:**

- [Enable or disable user app subscription](/docs/api/rest/reference/marketplace/methods/#operation/Enable/Disableuserappsubscription)
- [Update app pre-approval setting](/docs/api/rest/reference/marketplace/methods/#operation/Updateapppreapprovalsetting)
- [Add app allow requests for users](/docs/api/rest/reference/marketplace/methods/#operation/AddAppAllowRequestsForUsers)
- [Generate Zoom App Deeplink](/docs/api/rest/reference/marketplace/methods/#operation/GenerateZoomAppDeeplink)
- [Update an app by manifest](/docs/api/rest/reference/marketplace/methods/#operation/updateAppByManifest)
- [Create apps](/docs/api/rest/reference/marketplace/methods/#operation/CreateApps)
- [Update app's request status](/docs/api/rest/reference/marketplace/methods/#operation/updateAppRequestStatus)
- [Delete an app](/docs/api/rest/reference/marketplace/methods/#operation/deleteApp)
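
Every operation listed for `marketplace_app:write` is also listed for `marketplace_app:write:admin`. One way to use that overlap is to request the narrower scope whenever it suffices. This is a minimal sketch with operation IDs taken from the link anchors above. The helper is hypothetical, and it assumes operation coverage is the only criterion, ignoring whose apps are being changed.

```python
USER_OPS = {"deleteApp", "CreateApps", "updateAppByManifest"}
ADMIN_OPS = USER_OPS | {
    "Enable/Disableuserappsubscription",
    "Updateapppreapprovalsetting",
    "AddAppAllowRequestsForUsers",
    "GenerateZoomAppDeeplink",
    "updateAppRequestStatus",
}


def narrowest_write_scope(operations):
    """Hypothetical helper: smallest scope whose list covers all operations."""
    # Assumption: only operation coverage matters, not app ownership
    needed = set(operations)
    if needed <= USER_OPS:
        return "marketplace_app:write"
    if needed <= ADMIN_OPS:
        return "marketplace_app:write:admin"
    raise ValueError(f"not covered: {sorted(needed - ADMIN_OPS)}")


print(narrowest_write_scope(["CreateApps"]))  # marketplace_app:write
print(narrowest_write_scope(["CreateApps", "updateAppRequestStatus"]))
```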

### marketplace_custom_fields:read

Read custom field values

**Associated APIs:**

- [Get user's custom field values](/docs/api/rest/reference/marketplace/methods/#operation/getCustomFieldValues)

### marketplace_custom_fields:read:admin

Read custom field values

**Associated APIs:**

- [Get user's custom field values](/docs/api/rest/reference/marketplace/methods/#operation/getCustomFieldValues)

### marketplace_entitlement:read

View entitlements

**Associated APIs:**

- [Get app user entitlements](/docs/api/rest/reference/marketplace/methods/#operation/getAppUserEntitlementRequests)
- [Get a user's entitlements](/docs/api/rest/reference/marketplace/methods/#operation/getUserEntitlementRequests)

### marketplace_entitlement:read:admin

View entitlements

**Associated APIs:**

- [Get app user entitlements](/docs/api/rest/reference/marketplace/methods/#operation/getAppUserEntitlementRequests)
- [Get a user's entitlements](/docs/api/rest/reference/marketplace/methods/#operation/getUserEntitlementRequests)

## Meeting

### information_barriers:read:admin

View information barriers

**Associated APIs:**

- [List Information Barrier policies](/docs/api/rest/reference/account/methods/#operation/InformationBarriersList)
- [Get an Information Barrier policy by ID](/docs/api/rest/reference/account/methods/#operation/InformationBarriersGet)

### information_barriers:read:master

View information barriers

**Associated APIs:**

- [Get an Information Barrier policy by ID](/docs/api/rest/reference/account/ma/#operation/InformationBarriersGet)
- [List Information Barrier policies](/docs/api/rest/reference/account/ma/#operation/InformationBarriersList)

### information_barriers:write:admin

View and manage information barriers

**Associated APIs:**

- [Remove an Information Barrier policy](/docs/api/rest/reference/account/methods/#operation/InformationBarriersDelete)
- [Create an Information Barrier policy](/docs/api/rest/reference/account/methods/#operation/InformationBarriersCreate)
- [Update an Information Barrier policy](/docs/api/rest/reference/account/methods/#operation/InformationBarriersUpdate)

### information_barriers:write:master

View and manage information barriers

**Associated APIs:**

- [Remove an Information Barrier policy](/docs/api/rest/reference/account/ma/#operation/InformationBarriersDelete)
- [Create an Information Barrier policy](/docs/api/rest/reference/account/ma/#operation/InformationBarriersCreate)
- [Update an Information Barrier policy](/docs/api/rest/reference/account/ma/#operation/InformationBarriersUpdate)

### meeting:master

View and manage sub accounts' user meetings

**Associated APIs:**

- [List meeting registrants](/docs/api/rest/reference/zoom-api/ma/#operation/meetingRegistrants)
- [List meeting templates](/docs/api/rest/reference/zoom-api/ma/#operation/listMeetingTemplates)
- [Update livestream status](/docs/api/rest/reference/zoom-api/ma/#operation/meetingLiveStreamStatusUpdate)
- [List registration questions](/docs/api/rest/reference/zoom-api/ma/#operation/meetingRegistrantsQuestionsGet)
- [Add a meeting registrant](/docs/api/rest/reference/zoom-api/ma/#operation/meetingRegistrantCreate)
- [Create a meeting template from an existing meeting](/docs/api/rest/reference/zoom-api/ma/#operation/meetingTemplateCreate)
- [List past meeting instances](/docs/api/rest/reference/zoom-api/ma/#operation/pastMeetings)
- [List meetings](/docs/api/rest/reference/zoom-api/ma/#operation/meetings)
- [Use in-meeting controls](/docs/api/rest/reference/zoom-api/ma/#operation/inMeetingControl)
- [Create a meeting](/docs/api/rest/reference/zoom-api/ma/#operation/meetingCreate)
- [Get a meeting survey](/docs/api/rest/reference/zoom-api/ma/#operation/meetingSurveyGet)
- [Update a meeting](/docs/api/rest/reference/zoom-api/ma/#operation/meetingUpdate)
- [Update a meeting survey](/docs/api/rest/reference/zoom-api/ma/#operation/meetingSurveyUpdate)
- [Delete a meeting registrant](/docs/api/rest/reference/zoom-api/ma/#operation/meetingregistrantdelete)
- [List meeting polls](/docs/api/rest/reference/zoom-api/ma/#operation/meetingPolls)
- [Create a meeting's invite links](/docs/api/rest/reference/zoom-api/ma/#operation/meetingInviteLinksCreate)
- [Get livestream details](/docs/api/rest/reference/zoom-api/ma/#operation/getMeetingLiveStreamDetails)
- [Update registration questions](/docs/api/rest/reference/zoom-api/ma/#operation/meetingRegistrantQuestionUpdate)
- [Get a meeting registrant](/docs/api/rest/reference/zoom-api/ma/#operation/meetingRegistrantGet)
- [Update registrant's status](/docs/api/rest/reference/zoom-api/ma/#operation/meetingRegistrantStatus)
- [Get meeting invitation](/docs/api/rest/reference/zoom-api/ma/#operation/meetingInvitation)
- [Perform batch registration](/docs/api/rest/reference/zoom-api/ma/#operation/addBatchRegistrants)
- [Update a meeting poll](/docs/api/rest/reference/zoom-api/ma/#operation/meetingPollUpdate)
- [Get a meeting](/docs/api/rest/reference/zoom-api/ma/#operation/meeting)
- [Get a meeting poll](/docs/api/rest/reference/zoom-api/ma/#operation/meetingPollGet)
- [Delete a meeting survey](/docs/api/rest/reference/zoom-api/ma/#operation/meetingSurveyDelete)
- [Delete a meeting poll](/docs/api/rest/reference/zoom-api/ma/#operation/meetingPollDelete)
- [Delete a meeting](/docs/api/rest/reference/zoom-api/ma/#operation/meetingDelete)
- [Update meeting status](/docs/api/rest/reference/zoom-api/ma/#operation/meetingStatus)
- [Update a livestream](/docs/api/rest/reference/zoom-api/ma/#operation/meetingLiveStreamUpdate)
- [Get meeting's token](/docs/api/rest/reference/zoom-api/ma/#operation/meetingToken)
- [Create a meeting poll](/docs/api/rest/reference/zoom-api/ma/#operation/meetingPollCreate)
- [Perform batch poll creation](/docs/api/rest/reference/zoom-api/ma/#operation/createBatchPolls)

### meeting:read

View your meetings

**Associated APIs:**

- [Get livestream details](/docs/api/rest/reference/zoom-api/methods/#operation/getMeetingLiveStreamDetails)
- [List past meeting instances](/docs/api/rest/reference/zoom-api/methods/#operation/pastMeetings)
- [Get a meeting survey](/docs/api/rest/reference/zoom-api/methods/#operation/meetingSurveyGet)
- [Get a meeting registrant](/docs/api/rest/reference/zoom-api/methods/#operation/meetingRegistrantGet)
- [List meetings](/docs/api/rest/reference/zoom-api/methods/#operation/meetings)
- [Get a meeting](/docs/api/rest/reference/zoom-api/methods/#operation/meeting)
- [List a past meeting's poll results](/docs/api/rest/reference/zoom-api/methods/#operation/listPastMeetingPolls)
- [Get past meeting details](/docs/api/rest/reference/zoom-api/methods/#operation/pastMeetingDetails)
- [List past meetings' Q&A](/docs/api/rest/reference/zoom-api/methods/#operation/listPastMeetingQA)
- [List meeting templates](/docs/api/rest/reference/zoom-api/methods/#operation/listMeetingTemplates)
- [Get past meeting participants](/docs/api/rest/reference/zoom-api/methods/#operation/pastMeetingParticipants)
- [List registration questions](/docs/api/rest/reference/zoom-api/methods/#operation/meetingRegistrantsQuestionsGet)
- [Get meeting invitation](/docs/api/rest/reference/zoom-api/methods/#operation/meetingInvitation)
- [List meeting registrants](/docs/api/rest/reference/zoom-api/methods/#operation/meetingRegistrants)
- [Get a meeting poll](/docs/api/rest/reference/zoom-api/methods/#operation/meetingPollGet)
- [List meeting polls](/docs/api/rest/reference/zoom-api/methods/#operation/meetingPolls)
- [List upcoming meetings](/docs/api/rest/reference/zoom-api/methods/#operation/listUpcomingMeeting)
- [Get meeting's token](/docs/api/rest/reference/zoom-api/methods/#operation/meetingToken)

### meeting:read:admin

View all user meetings

**Associated APIs:**

- [Get livestream details](/docs/api/rest/reference/zoom-api/methods/#operation/getMeetingLiveStreamDetails)
- [List a past meeting's poll results](/docs/api/rest/reference/zoom-api/methods/#operation/listPastMeetingPolls)
- [List meeting polls](/docs/api/rest/reference/zoom-api/methods/#operation/meetingPolls)
- [Get a meeting survey](/docs/api/rest/reference/zoom-api/methods/#operation/meetingSurveyGet)
- [List past meetings' Q&A](/docs/api/rest/reference/zoom-api/methods/#operation/listPastMeetingQA)
- [List past meeting instances](/docs/api/rest/reference/zoom-api/methods/#operation/pastMeetings)
- [Get past meeting participants](/docs/api/rest/reference/zoom-api/methods/#operation/pastMeetingParticipants)
- [List meetings](/docs/api/rest/reference/zoom-api/methods/#operation/meetings)
- [Get a meeting](/docs/api/rest/reference/zoom-api/methods/#operation/meeting)
- [Get past meeting details](/docs/api/rest/reference/zoom-api/methods/#operation/pastMeetingDetails)
- [List meeting templates](/docs/api/rest/reference/zoom-api/methods/#operation/listMeetingTemplates)
- [List meeting registrants](/docs/api/rest/reference/zoom-api/methods/#operation/meetingRegistrants)
- [List upcoming meetings](/docs/api/rest/reference/zoom-api/methods/#operation/listUpcomingMeeting)
- [List registration questions](/docs/api/rest/reference/zoom-api/methods/#operation/meetingRegistrantsQuestionsGet)
- [Get meeting's token](/docs/api/rest/reference/zoom-api/methods/#operation/meetingToken)
- [Get meeting invitation](/docs/api/rest/reference/zoom-api/methods/#operation/meetingInvitation)
- [Get a meeting registrant](/docs/api/rest/reference/zoom-api/methods/#operation/meetingRegistrantGet)
- [Get a meeting poll](/docs/api/rest/reference/zoom-api/methods/#operation/meetingPollGet)
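
`meeting:read` and `meeting:read:admin` list the same operations and differ in whose meetings the app can see. The sketch below pages through "List meetings" for a given user. The base URL, the `/users/{userId}/meetings` path, the `me` alias, and the `page_size` and `next_page_token` fields are assumptions to check against the linked reference. The injected `fetch` callable and the canned pages are hypothetical stand-ins for real HTTP calls.

```python
from urllib.parse import quote, urlencode

API_BASE = "https://api.zoom.us/v2"  # Assumption: REST base URL


def iter_meetings(fetch, user_id="me", page_size=30):
    """Hypothetical helper: yield meetings across all pages.

    Assumption: "me" targets the authorizing user (meeting:read), while
    another user's ID calls for meeting:read:admin.
    """
    token = ""
    while True:
        params = {"page_size": page_size}
        if token:
            params["next_page_token"] = token  # Assumed pagination cursor
        url = f"{API_BASE}/users/{quote(user_id, safe='')}/meetings?{urlencode(params)}"
        page = fetch(url)  # fetch returns the decoded JSON body
        yield from page.get("meetings", [])
        token = page.get("next_page_token", "")
        if not token:  # An empty cursor marks the last page
            return


# Canned responses standing in for two API pages
pages = iter([
    {"meetings": [{"id": 1}], "next_page_token": "abc"},
    {"meetings": [{"id": 2}], "next_page_token": ""},
])
ids = [m["id"] for m in iter_meetings(lambda url: next(pages))]
print(ids)  # [1, 2]
```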

### meeting:write

View and manage your meetings

**Associated APIs:**

- [Update registrant's status](/docs/api/rest/reference/zoom-api/methods/#operation/meetingRegistrantStatus)
- [Add a meeting app](/docs/api/rest/reference/zoom-api/methods/#operation/meetingAppAdd)
- [Update livestream status](/docs/api/rest/reference/zoom-api/methods/#operation/meetingLiveStreamStatusUpdate)
- [Add a meeting registrant](/docs/api/rest/reference/zoom-api/methods/#operation/meetingRegistrantCreate)
- [Delete a meeting poll](/docs/api/rest/reference/zoom-api/methods/#operation/meetingPollDelete)
- [Update a meeting poll](/docs/api/rest/reference/zoom-api/methods/#operation/meetingPollUpdate)
- [Delete a meeting survey](/docs/api/rest/reference/zoom-api/methods/#operation/meetingSurveyDelete)
- [Delete a meeting registrant](/docs/api/rest/reference/zoom-api/methods/#operation/meetingregistrantdelete)
- [Delete a live meeting message](/docs/api/rest/reference/zoom-api/methods/#operation/deleteMeetingChatMessageById)
- [Update registration questions](/docs/api/rest/reference/zoom-api/methods/#operation/meetingRegistrantQuestionUpdate)
- [Create a meeting poll](/docs/api/rest/reference/zoom-api/methods/#operation/meetingPollCreate)
- [Perform batch poll creation](/docs/api/rest/reference/zoom-api/methods/#operation/createBatchPolls)
- [Perform batch registration](/docs/api/rest/reference/zoom-api/methods/#operation/addBatchRegistrants)
- [Create a meeting](/docs/api/rest/reference/zoom-api/methods/#operation/meetingCreate)
- [Delete a meeting app](/docs/api/rest/reference/zoom-api/methods/#operation/meetingAppDelete)
- [Update a meeting](/docs/api/rest/reference/zoom-api/methods/#operation/meetingUpdate)
- [Create a meeting's invite links](/docs/api/rest/reference/zoom-api/methods/#operation/meetingInviteLinksCreate)
- [Update a livestream](/docs/api/rest/reference/zoom-api/methods/#operation/meetingLiveStreamUpdate)
- [Update a meeting survey](/docs/api/rest/reference/zoom-api/methods/#operation/meetingSurveyUpdate)
- [Update meeting status](/docs/api/rest/reference/zoom-api/methods/#operation/meetingStatus)
- [Delete a meeting](/docs/api/rest/reference/zoom-api/methods/#operation/meetingDelete)
- [Create a meeting template from an existing meeting](/docs/api/rest/reference/zoom-api/methods/#operation/meetingTemplateCreate)
- [Use in-meeting controls](/docs/api/rest/reference/zoom-api/methods/#operation/inMeetingControl)
- [Update participant Real-Time Media Streams (RTMS) app status](/docs/api/rest/reference/zoom-api/methods/#operation/meetingRTMSStatusUpdate)
- [Update a live meeting message](/docs/api/rest/reference/zoom-api/methods/#operation/updateMeetingChatMessageById)

### meeting:write:admin

View and manage all user meetings

**Associated APIs:**

- [Update a livestream](/docs/api/rest/reference/zoom-api/methods/#operation/meetingLiveStreamUpdate)
- [Perform batch registration](/docs/api/rest/reference/zoom-api/methods/#operation/addBatchRegistrants)
- [Create a meeting template from an existing meeting](/docs/api/rest/reference/zoom-api/methods/#operation/meetingTemplateCreate)
- [Delete a meeting app](/docs/api/rest/reference/zoom-api/methods/#operation/meetingAppDelete)
- [Create a meeting's invite links](/docs/api/rest/reference/zoom-api/methods/#operation/meetingInviteLinksCreate)
- [Update a meeting survey](/docs/api/rest/reference/zoom-api/methods/#operation/meetingSurveyUpdate)
- [Update meeting status](/docs/api/rest/reference/zoom-api/methods/#operation/meetingStatus)
- [Delete a live meeting message](/docs/api/rest/reference/zoom-api/methods/#operation/deleteMeetingChatMessageById)
- [Update a live meeting message](/docs/api/rest/reference/zoom-api/methods/#operation/updateMeetingChatMessageById)
- [Use in-meeting controls](/docs/api/rest/reference/zoom-api/methods/#operation/inMeetingControl)
- [Update participant Real-Time Media Streams (RTMS) app status](/docs/api/rest/reference/zoom-api/methods/#operation/meetingRTMSStatusUpdate)
- [Delete a meeting](/docs/api/rest/reference/zoom-api/methods/#operation/meetingDelete)
- [Create a meeting poll](/docs/api/rest/reference/zoom-api/methods/#operation/meetingPollCreate)
- [Delete a meeting survey](/docs/api/rest/reference/zoom-api/methods/#operation/meetingSurveyDelete)
- [Add a meeting app](/docs/api/rest/reference/zoom-api/methods/#operation/meetingAppAdd)
- [Update livestream status](/docs/api/rest/reference/zoom-api/methods/#operation/meetingLiveStreamStatusUpdate)
- [Add a meeting registrant](/docs/api/rest/reference/zoom-api/methods/#operation/meetingRegistrantCreate)
- [Delete a meeting registrant](/docs/api/rest/reference/zoom-api/methods/#operation/meetingregistrantdelete)
- [Delete a meeting poll](/docs/api/rest/reference/zoom-api/methods/#operation/meetingPollDelete)
- [Perform batch poll creation](/docs/api/rest/reference/zoom-api/methods/#operation/createBatchPolls)
- [Create a meeting](/docs/api/rest/reference/zoom-api/methods/#operation/meetingCreate)
- [Update a meeting](/docs/api/rest/reference/zoom-api/methods/#operation/meetingUpdate)
- [Update registrant's status](/docs/api/rest/reference/zoom-api/methods/#operation/meetingRegistrantStatus)
- [Update a meeting poll](/docs/api/rest/reference/zoom-api/methods/#operation/meetingPollUpdate)
- [Update registration questions](/docs/api/rest/reference/zoom-api/methods/#operation/meetingRegistrantQuestionUpdate)
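
A minimal sketch of preparing a "Create a meeting" call, which both `meeting:write` and `meeting:write:admin` list. The base URL, the `/users/{userId}/meetings` path, the `me` alias, the body fields, and `type` 2 meaning a scheduled meeting are assumptions to verify in the linked reference. The helper and sample values are hypothetical, and nothing is sent.

```python
import json
import urllib.request
from datetime import datetime, timezone
from urllib.parse import quote

API_BASE = "https://api.zoom.us/v2"  # Assumption: REST base URL


def build_create_meeting(token, topic, start, minutes, user_id="me"):
    """Hypothetical helper: prepare a POST that schedules a meeting."""
    payload = {
        "topic": topic,
        "type": 2,  # Assumption: 2 = scheduled meeting
        # Normalize to UTC so the timestamp is unambiguous
        "start_time": start.astimezone(timezone.utc).strftime("%Y-%m-%dT%H:%M:%SZ"),
        "duration": minutes,  # Assumption: duration is in minutes
    }
    return urllib.request.Request(
        f"{API_BASE}/users/{quote(user_id, safe='')}/meetings",  # Assumed path
        data=json.dumps(payload).encode("utf-8"),
        headers={
            "Authorization": f"Bearer {token}",
            "Content-Type": "application/json",
        },
        method="POST",
    )


start = datetime(2030, 1, 15, 9, 0, tzinfo=timezone.utc)
req = build_create_meeting("ACCESS_TOKEN", "Planning", start, 30)
print(req.full_url)
```

Passing another user's ID as `user_id` is the case where `meeting:write:admin` would likely be needed.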

### meeting:write:admin:sip_dialing

Get CRC dial string with passcode

**Associated APIs:**

- [Get a meeting SIP URI with passcode](/docs/api/rest/reference/zoom-api/methods/#operation/getSipDialingWithPasscode)

### meeting:write:sip_dialing

Get CRC dial string with passcode

**Associated APIs:**

- [Get a meeting SIP URI with passcode](/docs/api/rest/reference/zoom-api/methods/#operation/getSipDialingWithPasscode)
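
Names such as `meeting:write:admin:sip_dialing` and `meeting:write:sip_dialing` add a trailing qualifier to the usual resource, action, and level segments. The parser below is a sketch of that naming pattern as inferred from the scopes on this page, not a documented grammar. The field names and the `"user"` default for scopes with no level segment are assumptions.

```python
from typing import NamedTuple, Optional

LEVELS = {"admin", "master"}  # Level segments seen in this reference


class Scope(NamedTuple):
    """Hypothetical breakdown of a classic scope name."""
    resource: str
    action: Optional[str]
    level: str
    qualifier: Optional[str]


def parse_scope(name):
    resource, *rest = name.split(":")
    # Scopes like meeting:master have no action segment
    action = rest.pop(0) if rest and rest[0] not in LEVELS else None
    # Assumption: no level segment means a user-level scope
    level = rest.pop(0) if rest and rest[0] in LEVELS else "user"
    qualifier = rest[0] if rest else None
    return Scope(resource, action, level, qualifier)


for name in ("meeting:master", "meeting:write:sip_dialing",
             "meeting:write:admin:sip_dialing"):
    print(parse_scope(name))
```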

### meeting_summary:master

View and manage sub accounts' user meeting summaries

**Associated APIs:**

- [Get a meeting or webinar summary](/docs/api/rest/reference/zoom-api/ma/#operation/Getameetingsummary)
- [List an account's meeting or webinar summaries](/docs/api/rest/reference/zoom-api/ma/#operation/Listmeetingsummaries)
- [Delete a meeting or webinar summary](/docs/api/rest/reference/zoom-api/ma/#operation/Deletemeetingorwebinarsummary)

### meeting_summary:read

View your meeting summaries

**Associated APIs:**

- [Get a meeting or webinar summary](/docs/api/rest/reference/zoom-api/methods/#operation/Getameetingsummary)

### meeting_summary:read:admin

View all user meeting summaries

**Associated APIs:**

- [List an account's meeting or webinar summaries](/docs/api/rest/reference/zoom-api/methods/#operation/Listmeetingsummaries)
- [Get a meeting or webinar summary](/docs/api/rest/reference/zoom-api/methods/#operation/Getameetingsummary)
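
The `meeting_summary` scopes (the three above, plus `meeting_summary:write` and `meeting_summary:write:admin` under Zoom Meeting) overlap, so an app can check which operations a token covers before calling the API. This minimal sketch takes its mapping from the operation IDs in the links for these scopes. It assumes the granted scopes arrive as a space-delimited string, as in standard OAuth 2.0 token responses. The constant and function names are hypothetical.

```python
# Hypothetical lookup table: scope -> operation IDs listed for that scope.
SUMMARY_SCOPES = {
    "meeting_summary:master": {
        "Getameetingsummary",
        "Listmeetingsummaries",
        "Deletemeetingorwebinarsummary",
    },
    "meeting_summary:read": {"Getameetingsummary"},
    "meeting_summary:read:admin": {"Getameetingsummary", "Listmeetingsummaries"},
    "meeting_summary:write": {"Deletemeetingorwebinarsummary"},
    "meeting_summary:write:admin": {"Deletemeetingorwebinarsummary"},
}


def allowed_summary_operations(granted: str) -> set:
    """Hypothetical helper: union of summary operations the granted scopes cover."""
    allowed = set()
    # Assumption: `granted` is a space-delimited scope string.
    for scope in granted.split():
        # Scopes outside this table contribute nothing.
        allowed |= SUMMARY_SCOPES.get(scope, set())
    return allowed
```

The `master` entries link to the `/ma/` reference pages while the others link to `/methods/`, so a matching operation ID does not imply the same request path.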

### meeting_token:read:admin:live_streaming

View live streaming meeting token information

**Associated APIs:**

- [Get a meeting's join token for live streaming](/docs/api/rest/reference/zoom-api/methods/#operation/meetingLiveStreamingJoinToken)

### meeting_token:read:admin:local_archiving

View local archiving meeting token information

**Associated APIs:**

- [Get a meeting's archive token for local archiving](/docs/api/rest/reference/zoom-api/methods/#operation/meetingLocalArchivingArchiveToken)

### meeting_token:read:admin:local_recording

View local recording meeting token information for an account's users

**Associated APIs:**

- [Get a meeting's join token for local recording](/docs/api/rest/reference/zoom-api/methods/#operation/meetingLocalRecordingJoinToken)

### meeting_token:read:live_streaming

View live streaming meeting token information

**Associated APIs:**

- [Get a meeting's join token for live streaming](/docs/api/rest/reference/zoom-api/methods/#operation/meetingLiveStreamingJoinToken)

### meeting_token:read:local_recording

View a user's local recording meeting token information

**Associated APIs:**

- [Get a meeting's join token for local recording](/docs/api/rest/reference/zoom-api/methods/#operation/meetingLocalRecordingJoinToken)
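
Live streaming and local recording tokens each have an admin and a non-admin scope, while local archiving is listed only with an admin scope. This minimal sketch checks for a matching scope and then builds the token URL. It assumes the `https://api.zoom.us/v2` base URL, a `/meetings/{meetingId}/jointoken/{kind}` path, and a space-delimited scope string, so verify the path against the linked operations. The constant and function names are hypothetical.

```python
# Assumption: base URL is not defined on this page.
API_BASE = "https://api.zoom.us/v2"

# Hypothetical lookup table: token kind -> scopes listed for it (any one suffices).
TOKEN_SCOPES = {
    "live_streaming": {
        "meeting_token:read:admin:live_streaming",
        "meeting_token:read:live_streaming",
    },
    "local_archiving": {"meeting_token:read:admin:local_archiving"},
    "local_recording": {
        "meeting_token:read:admin:local_recording",
        "meeting_token:read:local_recording",
    },
}


def meeting_token_url(meeting_id: int, kind: str, granted: str) -> str:
    """Hypothetical helper: return the token URL if a matching scope was granted."""
    accepted = TOKEN_SCOPES[kind]  # raises KeyError for an unknown kind
    # Assumption: `granted` is a space-delimited scope string.
    if accepted.isdisjoint(granted.split()):
        raise PermissionError(f"{kind} needs one of: {sorted(accepted)}")
    # Assumption: path layout for the join and archive token operations.
    return f"{API_BASE}/meetings/{meeting_id}/jointoken/{kind}"
```

Failing locally with the list of accepted scopes makes a missing grant easier to diagnose than a rejected API call.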

## Number Management

### number_management_numbers:read:admin

View all phone number details in "Number Management"

### number_management_numbers:read:master

View and manage sub accounts' phone number details in "Number Management"

### number_management_numbers:write:admin

Manage phone number details in "Number Management"

### number_management_numbers:write:master

Manage sub accounts' phone number details in "Number Management"

## PAC

### pac:master

**Associated APIs:**

- [List a user's PAC accounts](/docs/api/rest/reference/zoom-api/ma/#operation/userPACs)

### pac:read

View your audio conference info

**Associated APIs:**

- [List a user's PAC accounts](/docs/api/rest/reference/zoom-api/methods/#operation/userPACs)

### pac:read:admin

View all users' audio conference info

**Associated APIs:**

- [List a user's PAC accounts](/docs/api/rest/reference/zoom-api/methods/#operation/userPACs)
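
All three `pac` scopes cover the same `userPACs` operation, but `pac:master` links to the `/ma/` reference while the other two link to `/methods/`. This minimal sketch shows how the URL might differ between them. It assumes the `https://api.zoom.us/v2` base URL, a `/users/{userId}/pac` path, an `/accounts/{accountId}` prefix for master account calls, and `me` as the alias for the authorized user. The function name is hypothetical.

```python
from typing import Optional
from urllib.parse import quote

# Assumption: base URL is not defined on this page.
API_BASE = "https://api.zoom.us/v2"


def pac_accounts_url(user_id: str = "me", sub_account_id: Optional[str] = None) -> str:
    """Hypothetical helper: build the URL for listing a user's PAC accounts."""
    # Percent-encode the ID so values such as email addresses stay in one path segment.
    path = f"/users/{quote(user_id, safe='')}/pac"
    if sub_account_id is not None:
        # Assumption: pac:master calls target a sub account through this prefix.
        path = f"/accounts/{quote(sub_account_id, safe='')}{path}"
    return API_BASE + path
```

Under these assumptions, `pac:read` would use the default `me`, `pac:read:admin` would pass another user's ID, and `pac:master` would also pass a sub account ID.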

## Phone

### phone:master

View and manage all sub accounts' Zoom Phone information

**Associated APIs:**

- [Delete an extension's inbound block rule](/docs/api/rest/reference/phone/ma/#operation/DeleteExtensiontLevelInboundBlockRules)
- [Delete users from a directory](/docs/api/rest/reference/phone/ma/#operation/DeleteUsersFromDirectory)
- [Get device details](/docs/api/rest/reference/phone/ma/#operation/getADevice)
- [Get a list of monitoring groups on an account](/docs/api/rest/reference/phone/ma/#operation/listMonitoringGroup)
- [Upload fax file](/docs/api/rest/reference/phone/ma/#operation/UploadFaxFiles)
- [Update a user's profile](/docs/api/rest/reference/phone/ma/#operation/updateUserProfile)
- [Unassign a member](/docs/api/rest/reference/phone/ma/#operation/unassignMemberFromCallQueue)
- [Add audio items](/docs/api/rest/reference/phone/ma/#operation/AddAudioItem)
- [Update user policy](/docs/api/rest/reference/phone/ma/#operation/updateUserPolicy)
- [Add a Zoom Room to a Zoom Phone](/docs/api/rest/reference/phone/ma/#operation/addZoomRoom)
- [Update user level outbound calling exception rule](/docs/api/rest/reference/phone/ma/#operation/UpdateUserOutboundCallingExceptionRule)
- [Update an emergency address](/docs/api/rest/reference/phone/ma/#operation/updateEmergencyAddress)
- [Get call log details](/docs/api/rest/reference/phone/ma/#operation/getCallLogDetails)
- [Update an SLG policy setting](/docs/api/rest/reference/phone/ma/#operation/updateSLGPolicySubSetting)
- [List call logs](/docs/api/rest/reference/phone/ma/#operation/listCallLogsMetrics)
- [Get an auto receptionist](/docs/api/rest/reference/phone/ma/#operation/getAutoReceptionistDetail)
- [Delete a blocked list](/docs/api/rest/reference/phone/ma/#operation/deleteABlockedList)
- [List auto receptionists](/docs/api/rest/reference/phone/ma/#operation/listAutoReceptionists)
- [Assign a phone number to a user](/docs/api/rest/reference/phone/ma/#operation/assignPhoneNumber)
- [Download a phone recording transcript](/docs/api/rest/reference/phone/ma/#operation/phoneDownloadRecordingTranscript)
- [Add a policy subsetting to a call queue](/docs/api/rest/reference/phone/ma/#operation/addCQPolicySubSetting)
- [Update account level outbound calling countries or regions](/docs/api/rest/reference/phone/ma/#operation/UpdateAccountOutboundCallingCountriesOrRegions)
- [Add a client code to a call history](/docs/api/rest/reference/phone/ma/#operation/addClientCodeToCallHistory)
- [Assign phone numbers to a common area](/docs/api/rest/reference/phone/ma/#operation/assignPhoneNumbersToCommonArea)
- [Unassign a calling plan from the common area](/docs/api/rest/reference/phone/ma/#operation/unassignCallingPlansFromCommonArea)
- [Get blocked list details](/docs/api/rest/reference/phone/ma/#operation/getABlockedList)
- [Remove a member from a private directory](/docs/api/rest/reference/phone/ma/#operation/removeAMemberFromAPrivateDirectory)
- [Add phone numbers for users' customized outbound caller ID](/docs/api/rest/reference/phone/ma/#operation/addUserOutboundCallerNumbers)
- [Delete a call queue](/docs/api/rest/reference/phone/ma/#operation/deleteACallQueue)
- [List real time location for IP phones](/docs/api/rest/reference/phone/ma/#operation/listPhoneRealtimelocation)
- [Delete a shared line group](/docs/api/rest/reference/phone/ma/#operation/deleteASharedLineGroup)
- [Create a call queue](/docs/api/rest/reference/phone/ma/#operation/createCallQueue)
- [List opt statuses of phone numbers assigned to SMS campaign](/docs/api/rest/reference/phone/ma/#operation/getNumberCampaignOptStatus)
- [Update the group call pickup information](/docs/api/rest/reference/phone/ma/#operation/updateGCP)
- [Add members to roles](/docs/api/rest/reference/phone/ma/#operation/AddRoleMembers)
- [Get common area settings](/docs/api/rest/reference/phone/ma/#operation/getCommonAreaSettings)
- [Sync user's call history](/docs/api/rest/reference/phone/ma/#operation/syncUserCallHistory)
- [List setting templates](/docs/api/rest/reference/phone/ma/#operation/listSettingTemplates)
- [Get call QoS](/docs/api/rest/reference/phone/ma/#operation/getCallQoS)
- [List customized outbound caller ID phone numbers](/docs/api/rest/reference/phone/ma/#operation/listSiteCustomizeOutboundCallerNumbers)
- [List users' phone numbers for a customized outbound caller ID](/docs/api/rest/reference/phone/ma/#operation/listUserCustomizeOutboundCallerNumbers)
- [Get user voicemail details from a call log](/docs/api/rest/reference/phone/ma/#operation/getVoicemailDetailsByCallIdOrCallLogId)
- [Get group policy details](/docs/api/rest/reference/phone/ma/#operation/GetGroupPolicyDetails)
- [Delete an audio item](/docs/api/rest/reference/phone/ma/#operation/DeleteAudioItem)
- [Get user level outbound calling countries and regions](/docs/api/rest/reference/phone/ma/#operation/GetUserOutboundCallingCountriesAndRegions)
- [Update an alert setting](/docs/api/rest/reference/phone/ma/#operation/UpdateAnAlertSetting)
- [Delete a device](/docs/api/rest/reference/phone/ma/#operation/deleteADevice)
- [Create a blocked list](/docs/api/rest/reference/phone/ma/#operation/addAnumberToBlockedList)
- [Assign an entity to a device](/docs/api/rest/reference/phone/ma/#operation/addExtensionsToADevice)
- [Update recording status](/docs/api/rest/reference/phone/ma/#operation/UpdateRecordingStatus)
- [Update a user's shared access setting](/docs/api/rest/reference/phone/ma/#operation/updateUserSetting)
- [Remove a Zoom Room from a Zoom Phone account](/docs/api/rest/reference/phone/ma/#operation/RemoveZoomRoom)
- [Get account's call logs](/docs/api/rest/reference/phone/ma/#operation/accountCallLogs)
- [Delete an account's inbound blocked statistics](/docs/api/rest/reference/phone/ma/#operation/DeleteAccountLevelInboundBlockedStatistics)
- [Get fax charges usage report](/docs/api/rest/reference/phone/ma/#operation/Getfaxchargesusagereport)
- [List phone users](/docs/api/rest/reference/phone/ma/#operation/listPhoneUsers)
- [Update voicemail read status](/docs/api/rest/reference/phone/ma/#operation/updateVoicemailReadStatus)
- [Update a shared line group policy](/docs/api/rest/reference/phone/ma/#operation/updateSharedLineGroupPolicy)
- [Update a provision template](/docs/api/rest/reference/phone/ma/#operation/updateProvisionTemplate)
- [Delete common area level outbound calling exception rule](/docs/api/rest/reference/phone/ma/#operation/deleteCommonAreaOutboundCallingExceptionRule)
- [Delete directory backup routing rule](/docs/api/rest/reference/phone/ma/#operation/deleteRoutingRule)
- [Assign numbers to a call queue](/docs/api/rest/reference/phone/ma/#operation/assignPhoneToCallQueue)
- [List call queues](/docs/api/rest/reference/phone/ma/#operation/listCallQueues)
- [Add a site setting](/docs/api/rest/reference/phone/ma/#operation/addSiteSetting)
- [Add a setting template](/docs/api/rest/reference/phone/ma/#operation/addSettingTemplate)
- [Get emergency address details](/docs/api/rest/reference/phone/ma/#operation/getEmergencyAddress)
- [List audio items](/docs/api/rest/reference/phone/ma/#operation/ListAudioItems)
- [Update an audio item](/docs/api/rest/reference/phone/ma/#operation/UpdateAudioItem)
- [Get call queue recordings](/docs/api/rest/reference/phone/ma/#operation/getCallQueueRecordings)
- [List Zoom Rooms without Zoom Phone assignment](/docs/api/rest/reference/phone/ma/#operation/listUnassignedZoomRooms)
- [Add peering phone numbers](/docs/api/rest/reference/phone/ma/#operation/addPeeringPhoneNumbers)
- [Apply template to common areas](/docs/api/rest/reference/phone/ma/#operation/ApplyTemplatetoCommonAreas)
- [Update phone account settings](/docs/api/rest/reference/phone/ma/#operation/updatePhoneSettings)
- [Generate activation codes for common areas](/docs/api/rest/reference/phone/ma/#operation/Generateactivationcodesforcommonareas)
- [Update a shared line group](/docs/api/rest/reference/phone/ma/#operation/updateASharedLineGroup)
- [Delete an emergency location](/docs/api/rest/reference/phone/ma/#operation/deleteLocation)
- [List an extension's inbound block rules](/docs/api/rest/reference/phone/ma/#operation/ListExtensionLevelInboundBlockRules)
- [Remove a calling plan from a Zoom Room](/docs/api/rest/reference/phone/ma/#operation/unassignCallingPlanFromRoom)
- [Get phone account settings](/docs/api/rest/reference/phone/ma/#operation/phoneSetting)
- [List plan information](/docs/api/rest/reference/phone/ma/#operation/listPhonePlans)
- [Remove members from call pickup group](/docs/api/rest/reference/phone/ma/#operation/removeGCPMembers)
- [Update common area level outbound calling exception rule](/docs/api/rest/reference/phone/ma/#operation/UpdateCommonAreaOutboundCallingExceptionRule)
- [Get a phone number](/docs/api/rest/reference/phone/ma/#operation/getPhoneNumberDetails)
- [Add BYOC phone numbers](/docs/api/rest/reference/phone/ma/#operation/addBYOCNumber)
- [Update account policy](/docs/api/rest/reference/phone/ma/#operation/updateAccountPolicy)
- [Update auto delete field](/docs/api/rest/reference/phone/ma/#operation/UpdateAutoDeleteField)
- [List nomadic emergency services users](/docs/api/rest/reference/phone/ma/#operation/listUserNomadicEmergencyServices)
- [Get alert setting details](/docs/api/rest/reference/phone/ma/#operation/GetAlertSettingDetails)
- [Add members to a monitoring group](/docs/api/rest/reference/phone/ma/#operation/addMembers)
- [Add an external contact](/docs/api/rest/reference/phone/ma/#operation/addExternalContact)
- [Delete a user's call log](/docs/api/rest/reference/phone/ma/#operation/deleteCallLog)
- [Unassign all phone numbers](/docs/api/rest/reference/phone/ma/#operation/unassignAllPhoneNumsAutoReceptionist)
- [Get a Zoom Room under Zoom Phone license](/docs/api/rest/reference/phone/ma/#operation/getZoomRoom)
- [Delete site level outbound calling exception rule](/docs/api/rest/reference/phone/ma/#operation/deleteSiteOutboundCallingExceptionRule)
- [List shared line groups](/docs/api/rest/reference/phone/ma/#operation/listSharedLineGroups)
- [Delete an emergency address](/docs/api/rest/reference/phone/ma/#operation/deleteEmergencyAddress)
- [List activation codes](/docs/api/rest/reference/phone/ma/#operation/listActivationCodes)
- [Batch add emergency service locations](/docs/api/rest/reference/phone/ma/#operation/batchAddLocations)
- [List phone numbers](/docs/api/rest/reference/phone/ma/#operation/listCRPhoneNumbers)
- [Send fax](/docs/api/rest/reference/phone/ma/#operation/SendEFax)
- [List emergency addresses](/docs/api/rest/reference/phone/ma/#operation/listEmergencyAddresses)
- [List firmware update rules](/docs/api/rest/reference/phone/ma/#operation/ListFirmwareRules)
- [Get call recordings](/docs/api/rest/reference/phone/ma/#operation/getPhoneRecordings)
- [Update a phone number](/docs/api/rest/reference/phone/ma/#operation/updatePhoneNumberDetails)
- [Update user level outbound calling countries or regions](/docs/api/rest/reference/phone/ma/#operation/UpdateUserOutboundCallingCountriesOrRegions)
- [Update a device](/docs/api/rest/reference/phone/ma/#operation/updateADevice)
- [Unassign a member from a shared line group](/docs/api/rest/reference/phone/ma/#operation/deleteAMemberSLG)
- [Update an auto receptionist policy](/docs/api/rest/reference/phone/ma/#operation/updateAutoReceptionistPolicy)
- [Sync user's call logs](/docs/api/rest/reference/phone/ma/#operation/syncUserCallLogs)
- [Add an emergency address](/docs/api/rest/reference/phone/ma/#operation/addEmergencyAddress)
- [Add a policy setting to a shared line group](/docs/api/rest/reference/phone/ma/#operation/addSLGPolicySubSetting)
- [Get account policy details](/docs/api/rest/reference/phone/ma/#operation/GetAccountPolicyDetails)
- [List common areas](/docs/api/rest/reference/phone/ma/#operation/listCommonAreas)
- [Delete an external contact](/docs/api/rest/reference/phone/ma/#operation/deleteAExternalContact)
- [List ported numbers](/docs/api/rest/reference/phone/ma/#operation/listPortedNumbers)
- [Unassign members from a shared line group](/docs/api/rest/reference/phone/ma/#operation/deleteMembersOfSLG)
- [Get a provision template](/docs/api/rest/reference/phone/ma/#operation/GetProvisionTemplate)
- [Get user's recordings](/docs/api/rest/reference/phone/ma/#operation/phoneUserRecordings)
- [Delete a monitoring group](/docs/api/rest/reference/phone/ma/#operation/deleteMonitoringGroup)
- [Update a phone role](/docs/api/rest/reference/phone/ma/#operation/UpdatePhoneRole)
- [Delete a common area](/docs/api/rest/reference/phone/ma/#operation/deleteCommonArea)
- [Sync SMS by session ID](/docs/api/rest/reference/phone/ma/#operation/smsSessionSync)
- [Add common area level outbound calling exception rule](/docs/api/rest/reference/phone/ma/#operation/AddCommonAreaOutboundCallingExceptionRule)
- [Get members of a monitoring group](/docs/api/rest/reference/phone/ma/#operation/listMembers)
- [Get call details from call log](/docs/api/rest/reference/phone/ma/#operation/getCallLogMetricsDetails)
- [Add members to a call queue](/docs/api/rest/reference/phone/ma/#operation/addMembersToCallQueue)
- [List blocked lists](/docs/api/rest/reference/phone/ma/#operation/listBlockedList)
- [List tracked locations](/docs/api/rest/reference/phone/ma/#operation/listTrackedLocations)
- [Update common area PIN code](/docs/api/rest/reference/phone/ma/#operation/UpdateCommonAreaPinCode)
- [Get a phone site setting](/docs/api/rest/reference/phone/ma/#operation/getSiteSettingForType)
- [Add phone numbers for an account's customized outbound caller ID](/docs/api/rest/reference/phone/ma/#operation/addOutboundCallerNumbers)
- [List BYOC SIP trunks](/docs/api/rest/reference/phone/ma/#operation/listBYOCSIPTrunk)
- [Get SMS session details](/docs/api/rest/reference/phone/ma/#operation/smsSessionDetails)
- [Get call queue details](/docs/api/rest/reference/phone/ma/#operation/getACallQueue)
- [List users in directory](/docs/api/rest/reference/phone/ma/#operation/ListUsersFromDirectory)
- [Reboot a desk phone](/docs/api/rest/reference/phone/ma/#operation/rebootPhoneDevice)
- [Update opt statuses of phone numbers assigned to SMS campaign](/docs/api/rest/reference/phone/ma/#operation/updateNumberCampaignOptStatus)
- [Get monitoring group by ID](/docs/api/rest/reference/phone/ma/#operation/getMonitoringGroupById)
- [Get user's SMS sessions](/docs/api/rest/reference/phone/ma/#operation/userSmsSession)
- [Get SMS/MMS charges usage report](/docs/api/rest/reference/phone/ma/#operation/GetSMSChargesUsageReport)
- [Batch update device line key position](/docs/api/rest/reference/phone/ma/#operation/batchUpdateDeviceLineKeySetting)
- [Delete a user's shared access setting](/docs/api/rest/reference/phone/ma/#operation/deleteUserSetting)
- [Unassign an entity from the device](/docs/api/rest/reference/phone/ma/#operation/deleteExtensionFromADevice)
- [Assign phone numbers](/docs/api/rest/reference/phone/ma/#operation/assignPhoneNumbersAutoReceptionist)
- [Update emergency service location](/docs/api/rest/reference/phone/ma/#operation/updateLocation)
- [Assign a phone number to SMS campaign](/docs/api/rest/reference/phone/ma/#operation/assignCampaignPhoneNumbers)
- [List an account's inbound blocked statistics](/docs/api/rest/reference/phone/ma/#operation/ListAccountLevelInboundBlockedStatistics)
- [Update common area](/docs/api/rest/reference/phone/ma/#operation/updateCommonArea)
- [Download a phone voicemail](/docs/api/rest/reference/phone/ma/#operation/phoneDownloadVoicemailFile)
- [Delete firmware update rule](/docs/api/rest/reference/phone/ma/#operation/DeleteFirmwareUpdateRule)
- [Get account's SMS sessions](/docs/api/rest/reference/phone/ma/#operation/accountSmsSession)
- [Download fax file](/docs/api/rest/reference/phone/ma/#operation/Downloadfaxfile)
- [Add directory backup routing rule](/docs/api/rest/reference/phone/ma/#operation/addRoutingRule)
- [Get a user's profile settings](/docs/api/rest/reference/phone/ma/#operation/phoneUserSettings)
- [Get ported number details](/docs/api/rest/reference/phone/ma/#operation/getPortedNumbersDetails)
- [Unassign a phone number](/docs/api/rest/reference/phone/ma/#operation/unAssignPhoneNumCallQueue)
- [Delete a call recording](/docs/api/rest/reference/phone/ma/#operation/deleteCallRecording)
- [Get account voicemails](/docs/api/rest/reference/phone/ma/#operation/accountVoiceMails)
- [Add a device](/docs/api/rest/reference/phone/ma/#operation/addPhoneDevice)
- [List real time location for users](/docs/api/rest/reference/phone/ma/#operation/listUserRealtimeLocation)
- [Add an audio item for text-to-speech conversion](/docs/api/rest/reference/phone/ma/#operation/AddAnAudio)
- [Activate phone numbers](/docs/api/rest/reference/phone/ma/#operation/activeCRPhoneNumbers)
- [Add a user's shared access setting](/docs/api/rest/reference/phone/ma/#operation/addUserSetting)
- [Update peering phone numbers](/docs/api/rest/reference/phone/ma/#operation/updatePeeringPhoneNumbers)
- [Add members to a shared line group](/docs/api/rest/reference/phone/ma/#operation/addMembersToSharedLineGroup)
- [Get extension's fax logs](/docs/api/rest/reference/phone/ma/#operation/Getuser'sfaxlogs)
- [Update group policy](/docs/api/rest/reference/phone/ma/#operation/updateGroupPolicy)
- [Get operation logs report](/docs/api/rest/reference/phone/ma/#operation/getPSOperationLogs)
- [List phone sites](/docs/api/rest/reference/phone/ma/#operation/listPhoneSites)
- [Unassign phone numbers from common area](/docs/api/rest/reference/phone/ma/#operation/unassignPhoneNumbersFromCommonArea)
- [Add a client code to a call log](/docs/api/rest/reference/phone/ma/#operation/addClientCodeToCallLog)
- [Get directory backup routing rule](/docs/api/rest/reference/phone/ma/#operation/getRoutingRule)
- [Add a call handling setting](/docs/api/rest/reference/phone/ma/#operation/addCallHandling)
- [List phone roles](/docs/api/rest/reference/phone/ma/#operation/ListPhoneRoles)
- [List billing accounts](/docs/api/rest/reference/phone/ma/#operation/listBillingAccount)
- [Get account level outbound calling countries and regions](/docs/api/rest/reference/phone/ma/#operation/GetAccountOutboundCallingCountriesAndRegions)
- [Delete account level outbound calling exception rule](/docs/api/rest/reference/phone/ma/#operation/deleteAccountOutboundCallingExceptionRule)
- [Delete phone numbers for an account's customized outbound caller ID](/docs/api/rest/reference/phone/ma/#operation/deleteOutboundCallerNumbers)
- [Delete a phone role](/docs/api/rest/reference/phone/ma/#operation/DeletePhoneRole)
- [Post SMS message](/docs/api/rest/reference/phone/ma/#operation/postSmsMessage)
- [Delete a voicemail](/docs/api/rest/reference/phone/ma/#operation/deleteVoicemail)
- [Batch add users](/docs/api/rest/reference/phone/ma/#operation/batchAddUsers)
- [Get line key position and settings information](/docs/api/rest/reference/phone/ma/#operation/listLineKeySetting)
- [Sync desk phones](/docs/api/rest/reference/phone/ma/#operation/syncPhoneDevice)
- [Update an auto receptionist](/docs/api/rest/reference/phone/ma/#operation/updateAutoReceptionist)
- [Update user's calling plan](/docs/api/rest/reference/phone/ma/#operation/updateCallingPlan)
- [List account level outbound calling exception rules](/docs/api/rest/reference/phone/ma/#operation/listAccountOutboundCallingExceptionRule)
- [Get role information](/docs/api/rest/reference/phone/ma/#operation/getRoleInformation)
- [Update phone site details](/docs/api/rest/reference/phone/ma/#operation/updateSiteDetails)
- [List emergency service locations](/docs/api/rest/reference/phone/ma/#operation/listLocations)
- [List an account's customized outbound caller ID phone numbers](/docs/api/rest/reference/phone/ma/#operation/listCustomizeOutboundCallerNumbers)
- [Delete group call pickup objects](/docs/api/rest/reference/phone/ma/#operation/deleteGCP)
- [Get voicemail details](/docs/api/rest/reference/phone/ma/#operation/getVoicemailDetails)
- [Get emergency service location details](/docs/api/rest/reference/phone/ma/#operation/getLocation)
- [Add an emergency service location](/docs/api/rest/reference/phone/ma/#operation/addLocation)
- [Update auto receptionist IVR](/docs/api/rest/reference/phone/ma/#operation/updateAutoReceptionistIVR)
- [Update a user's profile settings](/docs/api/rest/reference/phone/ma/#operation/updateUserSettings)
- [Get auto receptionist IVR](/docs/api/rest/reference/phone/ma/#operation/getAutoReceptionistIVR)
- [List site level outbound calling exception rules](/docs/api/rest/reference/phone/ma/#operation/listSiteOutboundCallingExceptionRule)
- [Update a setting template](/docs/api/rest/reference/phone/ma/#operation/updateSettingTemplate)
- [Get group phone settings](/docs/api/rest/reference/phone/ma/#operation/getGroupPhoneSettings)
- [Add members to a private directory](/docs/api/rest/reference/phone/ma/#operation/addMembersToAPrivateDirectory)
- [List updatable firmware](/docs/api/rest/reference/phone/ma/#operation/ListFirmwares)
- [Add a group call pickup object](/docs/api/rest/reference/phone/ma/#operation/addGCP)
- [Download a phone recording](/docs/api/rest/reference/phone/ma/#operation/phoneDownloadRecordingFile)
- [Get site level outbound calling countries and regions](/docs/api/rest/reference/phone/ma/#operation/GetSiteOutboundCallingCountriesAndRegions)
- [Mark a phone number as blocked for all extensions](/docs/api/rest/reference/phone/ma/#operation/MarkPhoneNumberAsBlockedForAllExtensions)
- [Delete a call handling setting](/docs/api/rest/reference/phone/ma/#operation/deleteCallHandling)
- [List common area level outbound calling exception rules](/docs/api/rest/reference/phone/ma/#operation/listCommonAreaOutboundCallingExceptionRule)
- [Delete a line key setting](/docs/api/rest/reference/phone/ma/#operation/DeleteLineKey)
- [List opt statuses of phone numbers assigned to SMS consent](/docs/api/rest/reference/phone/ma/#operation/getNumberConsentOptStatus)
- [Create a monitoring group](/docs/api/rest/reference/phone/ma/#operation/createMonitoringGroup)
- [Remove all monitors or monitored members from a monitoring group](/docs/api/rest/reference/phone/ma/#operation/removeMembers)
- [Get setting template details](/docs/api/rest/reference/phone/ma/#operation/getSettingTemplate)
- [Delete a non-primary auto receptionist](/docs/api/rest/reference/phone/ma/#operation/deleteAutoReceptionist)
- [Update a call handling setting](/docs/api/rest/reference/phone/ma/#operation/updateCallHandling)
- [Create a phone site](/docs/api/rest/reference/phone/ma/#operation/createPhoneSite)
- [Update common area level outbound calling countries or regions](/docs/api/rest/reference/phone/ma/#operation/UpdateCommonAreaOutboundCallingCountriesOrRegions)
- [Get user AI call summary detail](/docs/api/rest/reference/phone/ma/#operation/getUserAICallSummary)
- [Get common area details](/docs/api/rest/reference/phone/ma/#operation/getACommonArea)
- [List directory backup routing rules](/docs/api/rest/reference/phone/ma/#operation/listRoutingRule)
- [Update the site setting](/docs/api/rest/reference/phone/ma/#operation/updateSiteSetting)
- [Delete a site setting](/docs/api/rest/reference/phone/ma/#operation/deleteSiteSetting)
- [Delete unassigned phone numbers](/docs/api/rest/reference/phone/ma/#operation/deleteUnassignedPhoneNumbers)
- [Delete a phone site](/docs/api/rest/reference/phone/ma/#operation/deletePhoneSite)
- [List an account's Zoom Phone settings](/docs/api/rest/reference/phone/ma/#operation/listZoomPhoneAccountSettings)
- [Get fax log details](/docs/api/rest/reference/phone/ma/#operation/GetFaxLogDetails)
- [Get a shared line group policy](/docs/api/rest/reference/phone/ma/#operation/getSharedLineGroupPolicy)
- [Add customized outbound caller ID phone numbers](/docs/api/rest/reference/phone/ma/#operation/addSiteOutboundCallerNumbers)
- [Get a user's profile](/docs/api/rest/reference/phone/ma/#operation/phoneUser)
- [Get call pickup group by ID](/docs/api/rest/reference/phone/ma/#operation/GetGCP)
- [List call queue members](/docs/api/rest/reference/phone/ma/#operation/listCallQueueMembers)
- [List call pickup group members](/docs/api/rest/reference/phone/ma/#operation/listGCPMembers)
- [Duplicate a phone role](/docs/api/rest/reference/phone/ma/#operation/DuplicatePhoneRole)
- [Update a blocked list](/docs/api/rest/reference/phone/ma/#operation/updateBlockedList)
- [List members in a role](/docs/api/rest/reference/phone/ma/#operation/ListRoleMembers)
- [List group call pickup objects](/docs/api/rest/reference/phone/ma/#operation/listGCP)
- [Add a provision template](/docs/api/rest/reference/phone/ma/#operation/addProvisionTemplate)
- [Update a policy subsetting](/docs/api/rest/reference/phone/ma/#operation/updatePolicy)
- [List carrier peering phone numbers](/docs/api/rest/reference/phone/ma/#operation/listCarrierPeeringPhoneNumbers)
- [Assign calling plan to a user](/docs/api/rest/reference/phone/ma/#operation/assignCallingPlan)
- [Remove users' customized outbound caller ID phone numbers](/docs/api/rest/reference/phone/ma/#operation/deleteUserOutboundCallerNumbers)
- [Delete a user's call history](/docs/api/rest/reference/phone/ma/#operation/deleteUserCallHistory)
- [List SMS campaigns](/docs/api/rest/reference/phone/ma/#operation/listAccountSMSCampaigns)
- [Delete common area setting](/docs/api/rest/reference/phone/ma/#operation/deleteCommonAreaSetting)
- [Add members to a call pickup group](/docs/api/rest/reference/phone/ma/#operation/addGCPMembers)
- [List devices](/docs/api/rest/reference/phone/ma/#operation/listPhoneDevices)
- [Update a monitoring group](/docs/api/rest/reference/phone/ma/#operation/updateMonitoringGroup)
- [List private directory members](/docs/api/rest/reference/phone/ma/#operation/listPrivateDirectoryMembers)
- [List user's SMS sessions in descending order](/docs/api/rest/reference/phone/ma/#operation/GetSmsSessions)
- [Remove a phone number from a Zoom Room](/docs/api/rest/reference/phone/ma/#operation/UnassignPhoneNumberFromZoomRoom)
- [List shared line appearances](/docs/api/rest/reference/phone/ma/#operation/listSharedLineAppearances)
- [Add users to a directory](/docs/api/rest/reference/phone/ma/#operation/AddUsersToDirectory)
- [Remove customized outbound caller ID phone numbers](/docs/api/rest/reference/phone/ma/#operation/deleteSiteOutboundCallerNumbers)
- [Delete a phone number](/docs/api/rest/reference/phone/ma/#operation/deleteCRPhoneNumber)
- [Add an account's inbound block rule](/docs/api/rest/reference/phone/ma/#operation/AddAccountLevelInboundBlockRules)
- [Add common area setting](/docs/api/rest/reference/phone/ma/#operation/AddCommonAreaSetting)
- [Remove a member from a monitoring group](/docs/api/rest/reference/phone/ma/#operation/removeMember)
- [Delete an account's inbound block rule](/docs/api/rest/reference/phone/ma/#operation/DeleteAccountLevelInboundBlockRules)
- [List alert settings with paging query](/docs/api/rest/reference/phone/ma/#operation/ListAlertSettingsWithPagingQuery)
- [Get external contact details](/docs/api/rest/reference/phone/ma/#operation/getAExternalContact)
- [Update an account's inbound block rule](/docs/api/rest/reference/phone/ma/#operation/UpdateAccountLevelInboundBlockRule)
- [Assign phone numbers to a Zoom Room](/docs/api/rest/reference/phone/ma/#operation/assignPhoneNumberToZoomRoom)
- [List past call metrics](/docs/api/rest/reference/phone/ma/#operation/listPastCallMetrics)
- [List smartphones](/docs/api/rest/reference/phone/ma/#operation/ListSmartphones)
- [Update external contact](/docs/api/rest/reference/phone/ma/#operation/updateExternalContact)
- [Add a common area](/docs/api/rest/reference/phone/ma/#operation/addCommonArea)
- [Create a shared line group](/docs/api/rest/reference/phone/ma/#operation/createASharedLineGroup)
- [Get an audio item](/docs/api/rest/reference/phone/ma/#operation/GetAudioItem)
- [List an account's inbound block rules](/docs/api/rest/reference/phone/ma/#operation/ListAccountLevelInboundBlockRules)
- [Add an alert setting](/docs/api/rest/reference/phone/ma/#operation/AddAnAlertSetting)
- [Delete user level outbound calling exception rule](/docs/api/rest/reference/phone/ma/#operation/deleteUserOutboundCallingExceptionRule)
- [Update site level outbound calling exception rule](/docs/api/rest/reference/phone/ma/#operation/UpdateSiteOutboundCallingExceptionRule)
- [Remove peering phone numbers](/docs/api/rest/reference/phone/ma/#operation/deletePeeringPhoneNumbers)
- [Add account level outbound calling exception rule](/docs/api/rest/reference/phone/ma/#operation/AddAccountOutboundCallingExceptionRule)
- [Delete members in a role](/docs/api/rest/reference/phone/ma/#operation/DelRoleMembers)
- [Update a call queue's policy subsetting](/docs/api/rest/reference/phone/ma/#operation/updateCQPolicySubSetting)
- [Update common area setting](/docs/api/rest/reference/phone/ma/#operation/UpdateCommonAreaSetting)
- [List user's opt statuses of phone numbers](/docs/api/rest/reference/phone/ma/#operation/getUserNumberCampaignOptStatus)
- [Update a Zoom Room under Zoom Phone license](/docs/api/rest/reference/phone/ma/#operation/updateZoomRoom)
- [Update multiple users' properties in batch](/docs/api/rest/reference/phone/ma/#operation/updateUsersPropertiesInBatch)
- [Update a private directory member](/docs/api/rest/reference/phone/ma/#operation/updateAPrivateDirectoryMember)
- [Add users to a directory of a site](/docs/api/rest/reference/phone/ma/#operation/AddUsersToDirectoryBySite)
- [Create phone numbers](/docs/api/rest/reference/phone/ma/#operation/createCRPhoneNumbers)
- [Update directory backup routing rule](/docs/api/rest/reference/phone/ma/#operation/updateRoutingRule)
- [List SIP groups](/docs/api/rest/reference/phone/ma/#operation/listSipGroups)
- [List users' permissions for location sharing](/docs/api/rest/reference/phone/ma/#operation/listUserLocationSharingPermission)
- [Get device line keys information](/docs/api/rest/reference/phone/ma/#operation/listDeviceLineKeySetting)
- [Update account level outbound calling exception rule](/docs/api/rest/reference/phone/ma/#operation/UpdateAccountOutboundCallingExceptionRule)
- [Update a site's unassigned phone numbers](/docs/api/rest/reference/phone/ma/#operation/updateSiteForUnassignedPhoneNumbers)
- [List peering phone numbers](/docs/api/rest/reference/phone/ma/#operation/listPeeringPhoneNumbers)
- [Get call charges usage report](/docs/api/rest/reference/phone/ma/#operation/GetCallChargesUsageReport)
- [Add a firmware update rule](/docs/api/rest/reference/phone/ma/#operation/AddFirmwareRule)
- [Update site level outbound calling countries or regions](/docs/api/rest/reference/phone/ma/#operation/UpdateSiteOutboundCallingCountriesOrRegions)
- [Get user policy details](/docs/api/rest/reference/phone/ma/#operation/GetUserPolicyDetails)
- [List calling plans](/docs/api/rest/reference/phone/ma/#operation/listCallingPlans)
- [Add an extension's inbound block rule](/docs/api/rest/reference/phone/ma/#operation/AddExtensiontLevelInboundBlockRules)
- [Get firmware update rule information](/docs/api/rest/reference/phone/ma/#operation/GetFirmwareRuleDetail)
- [Batch update line key position and settings information](/docs/api/rest/reference/phone/ma/#operation/BatchUpdateLineKeySetting)
- [Unassign all members](/docs/api/rest/reference/phone/ma/#operation/unassignAllMembers)
- [Get user's call logs](/docs/api/rest/reference/phone/ma/#operation/phoneUserCallLogs)
- [Update provision template of a device](/docs/api/rest/reference/phone/ma/#operation/updateProvisionTemplateToDevice)
- [Get account's fax logs](/docs/api/rest/reference/phone/ma/#operation/GetAccount'sFaxLogs)
- [Delete an alert setting](/docs/api/rest/reference/phone/ma/#operation/DeleteAnAlertSetting)
- [Unassign user's calling plan](/docs/api/rest/reference/phone/ma/#operation/unassignCallingPlan)
- [Get SMS by message ID](/docs/api/rest/reference/phone/ma/#operation/smsByMessageId)
- [Delete a policy subsetting](/docs/api/rest/reference/phone/ma/#operation/DeletePolicy)
- [Get recording by call ID](/docs/api/rest/reference/phone/ma/#operation/getPhoneRecordingsByCallIdOrCallLogId)
- [List detectable personal location users](/docs/api/rest/reference/phone/ma/#operation/listUserDetectablePersonalLocation)
- [List Zoom Rooms under Zoom Phone license](/docs/api/rest/reference/phone/ma/#operation/listZoomRooms)
- [Assign calling plans to a common area](/docs/api/rest/reference/phone/ma/#operation/assignCallingPlansToCommonArea)
- [Get common area level outbound calling countries and regions](/docs/api/rest/reference/phone/ma/#operation/GetCommonAreaOutboundCallingCountriesAndRegions)
- [List default emergency address users](/docs/api/rest/reference/phone/ma/#operation/listUserDefaultEmergencyAddress)
- [List provision templates](/docs/api/rest/reference/phone/ma/#operation/listAccountProvisionTemplate)
- [List external contacts](/docs/api/rest/reference/phone/ma/#operation/listExternalContacts)
- [Get an SMS campaign](/docs/api/rest/reference/phone/ma/#operation/GetSMSCampaign)
- [Delete a shared line group (SLG) policy setting](/docs/api/rest/reference/phone/ma/#operation/removeSLGPolicySubSetting)
- [Add an auto receptionist](/docs/api/rest/reference/phone/ma/#operation/addAutoReceptionist)
- [List users in a directory by site](/docs/api/rest/reference/phone/ma/#operation/ListUsersFromDirectoryBySite)
- [Get a shared line group](/docs/api/rest/reference/phone/ma/#operation/getASharedLineGroup)
- [Get phone site details](/docs/api/rest/reference/phone/ma/#operation/getASite)
- [Delete a call queue (CQ) policy setting](/docs/api/rest/reference/phone/ma/#operation/removeCQPolicySubSetting)
- [Assign calling plans to a Zoom Room](/docs/api/rest/reference/phone/ma/#operation/assignCallingPlanToRoom)
- [Get call handling settings](/docs/api/rest/reference/phone/ma/#operation/getCallHandling)
- [Add a policy subsetting](/docs/api/rest/reference/phone/ma/#operation/AddPolicy)
- [Get billing account details](/docs/api/rest/reference/phone/ma/#operation/GetABillingAccount)
- [Delete users from a directory of a site](/docs/api/rest/reference/phone/ma/#operation/DeleteUsersFromDirectoryBySite)
- [List user level outbound calling exception rules](/docs/api/rest/reference/phone/ma/#operation/listUserOutboundCallingExceptionRule)
- [Add site level outbound calling exception rule](/docs/api/rest/reference/phone/ma/#operation/AddSiteOutboundCallingExceptionRule)
- [Get user's voicemails](/docs/api/rest/reference/phone/ma/#operation/phoneUserVoiceMails)
- [Update firmware update rule](/docs/api/rest/reference/phone/ma/#operation/UpdateFirmwareRule)
- [Delete a provision template](/docs/api/rest/reference/phone/ma/#operation/deleteProvisionTemplate)
- [Get an auto receptionist policy](/docs/api/rest/reference/phone/ma/#operation/getAutoReceptionistsPolicy)
- [Add user level outbound calling exception rule](/docs/api/rest/reference/phone/ma/#operation/AddUserOutboundCallingExceptionRule)
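
The links above point to the `ma` reference pages, which appear to cover the master account variants of these APIs. The following is a minimal sketch of how such a call might be addressed, using "List calling plans" as the example. The base URL, the `/accounts/{accountId}` prefix, and the `/phone/calling_plans` path are assumptions to check against the linked pages; `sub_account_request` and the placeholder values are hypothetical. The sketch only builds the request and does not send it.

```python
from urllib.parse import quote
from urllib.request import Request

# Assumption: base URL of the Zoom REST API.
API_BASE = "https://api.zoom.us/v2"


def sub_account_request(token: str, account_id: str, path: str) -> Request:
    """Hypothetical helper: build a GET request that targets one sub account."""
    # Assumption: master account calls prefix the path with /accounts/{accountId}.
    # quote() with safe="" keeps the ID inside a single path segment.
    url = f"{API_BASE}/accounts/{quote(account_id, safe='')}{path}"
    return Request(url, headers={"Authorization": f"Bearer {token}"}, method="GET")


# Placeholder token and ID; the path is an assumption for "List calling plans".
request = sub_account_request("ACCESS_TOKEN", "SUB_ACCOUNT_ID", "/phone/calling_plans")
print(request.full_url)
```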

### phone:read

View your phone information

**Associated APIs:**

- [List user's opt statuses of phone numbers](/docs/api/rest/reference/phone/methods/#operation/getUserNumberCampaignOptStatus)
- [Download fax file](/docs/api/rest/reference/phone/methods/#operation/Downloadfaxfile)
- [Download a phone recording transcript](/docs/api/rest/reference/phone/methods/#operation/phoneDownloadRecordingTranscript)
- [Get call element](/docs/api/rest/reference/phone/methods/#operation/getCallElement)
- [Get a user's profile settings](/docs/api/rest/reference/phone/methods/#operation/phoneUserSettings)
- [Sync user's call logs](/docs/api/rest/reference/phone/methods/#operation/syncUserCallLogs)
- [List user's SMS sessions in descending order](/docs/api/rest/reference/phone/methods/#operation/GetSmsSessions)
- [List an extension's inbound block rules](/docs/api/rest/reference/phone/methods/#operation/ListExtensionLevelInboundBlockRules)
- [Download a phone recording](/docs/api/rest/reference/phone/methods/#operation/phoneDownloadRecordingFile)
- [Get user's recordings](/docs/api/rest/reference/phone/methods/#operation/phoneUserRecordings)
- [Get device line keys information](/docs/api/rest/reference/phone/methods/#operation/listDeviceLineKeySetting)
- [Sync user's call history](/docs/api/rest/reference/phone/methods/#operation/syncUserCallHistory)
- [Get user's voicemails](/docs/api/rest/reference/phone/methods/#operation/phoneUserVoiceMails)
- [Get user AI call summary detail](/docs/api/rest/reference/phone/methods/#operation/getUserAICallSummary)
- [Get extension's fax logs](/docs/api/rest/reference/phone/methods/#operation/Getuser'sfaxlogs)
- [Get call history detail](/docs/api/rest/reference/phone/methods/#operation/getCallHistoryDetail)
- [List users' phone numbers for a customized outbound caller ID](/docs/api/rest/reference/phone/methods/#operation/listUserCustomizeOutboundCallerNumbers)
- [Get user voicemail details from a call log](/docs/api/rest/reference/phone/methods/#operation/getVoicemailDetailsByCallIdOrCallLogId)
- [List audio items](/docs/api/rest/reference/phone/methods/#operation/ListAudioItems)
- [Get user's call logs](/docs/api/rest/reference/phone/methods/#operation/phoneUserCallLogs)
- [Sync SMS by session ID](/docs/api/rest/reference/phone/methods/#operation/smsSessionSync)
- [Get SMS session details](/docs/api/rest/reference/phone/methods/#operation/smsSessionDetails)
- [Get voicemail details](/docs/api/rest/reference/phone/methods/#operation/getVoicemailDetails)
- [Get a user's profile](/docs/api/rest/reference/phone/methods/#operation/phoneUser)
- [Get call log details](/docs/api/rest/reference/phone/methods/#operation/getCallLogDetails)
- [Get line key position and settings information](/docs/api/rest/reference/phone/methods/#operation/listLineKeySetting)
- [Get an audio item](/docs/api/rest/reference/phone/methods/#operation/GetAudioItem)
- [Get user's SMS sessions](/docs/api/rest/reference/phone/methods/#operation/userSmsSession)
- [Get SMS by message ID](/docs/api/rest/reference/phone/methods/#operation/smsByMessageId)
- [Download a phone voicemail](/docs/api/rest/reference/phone/methods/#operation/phoneDownloadVoicemailFile)
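
Some APIs, such as "Get a user's profile", are listed under both `phone:read` and `phone:read:admin`. A client can check which scope it was granted before making the call. This is a minimal sketch, assuming the token response carries a space-separated `scope` field as in standard OAuth 2.0; `has_any_scope` and the sample response are hypothetical.

```python
def has_any_scope(token_response: dict, accepted: set) -> bool:
    """Hypothetical helper: True if the token holds at least one accepted scope."""
    # Assumption: granted scopes arrive as one space-separated string.
    granted = set(token_response.get("scope", "").split())
    return not granted.isdisjoint(accepted)


# Both scopes list "Get a user's profile" as an associated API.
PROFILE_SCOPES = {"phone:read", "phone:read:admin"}

# Hypothetical token response with a placeholder access token.
token_response = {"access_token": "ACCESS_TOKEN", "scope": "phone:read phone:write"}
can_read_profile = has_any_scope(token_response, PROFILE_SCOPES)
```

Splitting the string into a set compares whole scope names. A substring check would be wrong here, because `phone:read` is a prefix of `phone:read:admin`.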

### phone:read:admin

View all users' phone information

**Associated APIs:**

- [Get directory backup routing rule](/docs/api/rest/reference/phone/methods/#operation/getRoutingRule)
- [List emergency addresses](/docs/api/rest/reference/phone/methods/#operation/listEmergencyAddresses)
- [Get call history detail](/docs/api/rest/reference/phone/ma/#operation/getCallHistoryDetail)
- [Get a phone number](/docs/api/rest/reference/phone/methods/#operation/getPhoneNumberDetails)
- [Get a provision template](/docs/api/rest/reference/phone/methods/#operation/GetProvisionTemplate)
- [Get call charges usage report](/docs/api/rest/reference/phone/methods/#operation/GetCallChargesUsageReport)
- [List user's SMS sessions in descending order](/docs/api/rest/reference/phone/methods/#operation/GetSmsSessions)
- [Get an audio item](/docs/api/rest/reference/phone/methods/#operation/GetAudioItem)
- [List alert settings with paging query](/docs/api/rest/reference/phone/methods/#operation/ListAlertSettingsWithPagingQuery)
- [List phone numbers](/docs/api/rest/reference/phone/methods/#operation/listCRPhoneNumbers)
- [List an account's inbound block rules](/docs/api/rest/reference/phone/methods/#operation/ListAccountLevelInboundBlockRules)
- [List phone role targets](/docs/api/rest/reference/phone/methods/#operation/ListPhoneRoleTargets)
- [List ported numbers](/docs/api/rest/reference/phone/methods/#operation/listPortedNumbers)
- [Get external contact details](/docs/api/rest/reference/phone/methods/#operation/getAExternalContact)
- [List firmware update rules](/docs/api/rest/reference/phone/methods/#operation/ListFirmwareRules)
- [List default emergency address users](/docs/api/rest/reference/phone/methods/#operation/listUserDefaultEmergencyAddress)
- [Get device line keys information](/docs/api/rest/reference/phone/methods/#operation/listDeviceLineKeySetting)
- [Get SMS by message ID](/docs/api/rest/reference/phone/methods/#operation/smsByMessageId)
- [List common areas](/docs/api/rest/reference/phone/methods/#operation/listCommonAreas)
- [Get user's SMS sessions](/docs/api/rest/reference/phone/methods/#operation/userSmsSession)
- [Get emergency address details](/docs/api/rest/reference/phone/methods/#operation/getEmergencyAddress)
- [List BYOC SIP trunks](/docs/api/rest/reference/phone/methods/#operation/listBYOCSIPTrunk)
- [Get call recordings](/docs/api/rest/reference/phone/methods/#operation/getPhoneRecordings)
- [List users' permissions for location sharing](/docs/api/rest/reference/phone/methods/#operation/listUserLocationSharingPermission)
- [List past call metrics](/docs/api/rest/reference/phone/methods/#operation/listPastCallMetrics)
- [Get account policy details](/docs/api/rest/reference/phone/methods/#operation/GetAccountPolicyDetails)
- [Get a shared line group policy](/docs/api/rest/reference/phone/methods/#operation/getSharedLineGroupPolicy)
- [Get user's call logs](/docs/api/rest/reference/phone/methods/#operation/phoneUserCallLogs)
- [Get a Zoom Room under Zoom Phone license](/docs/api/rest/reference/phone/methods/#operation/getZoomRoom)
- [List shared line groups](/docs/api/rest/reference/phone/methods/#operation/listSharedLineGroups)
- [List user's opt statuses of phone numbers](/docs/api/rest/reference/phone/methods/#operation/getUserNumberCampaignOptStatus)
- [Sync user's call logs](/docs/api/rest/reference/phone/methods/#operation/syncUserCallLogs)
- [List calling plans](/docs/api/rest/reference/phone/methods/#operation/listCallingPlans)
- [List blocked lists](/docs/api/rest/reference/phone/methods/#operation/listBlockedList)
- [Get call details from call log](/docs/api/rest/reference/phone/methods/#operation/getCallLogMetricsDetails)
- [Get firmware update rule information](/docs/api/rest/reference/phone/methods/#operation/GetFirmwareRuleDetail)
- [Get members of a monitoring group](/docs/api/rest/reference/phone/methods/#operation/listMembers)
- [List users in directory](/docs/api/rest/reference/phone/methods/#operation/ListUsersFromDirectory)
- [List peering phone numbers](/docs/api/rest/reference/phone/methods/#operation/listPeeringPhoneNumbers)
- [Get SMS/MMS charges usage report](/docs/api/rest/reference/phone/methods/#operation/GetSMSChargesUsageReport)
- [Get user's recordings](/docs/api/rest/reference/phone/methods/#operation/phoneUserRecordings)
- [List detectable personal location users](/docs/api/rest/reference/phone/methods/#operation/listUserDetectablePersonalLocation)
- [Get account's fax logs](/docs/api/rest/reference/phone/methods/#operation/GetAccount'sFaxLogs)
- [Get ported numbers details](/docs/api/rest/reference/phone/methods/#operation/getPortedNumbersDetails)
- [Get common area settings](/docs/api/rest/reference/phone/methods/#operation/getCommonAreaSettings)
- [List SIP groups](/docs/api/rest/reference/phone/methods/#operation/listSipGroups)
- [Get recording by call ID](/docs/api/rest/reference/phone/methods/#operation/getPhoneRecordingsByCallIdOrCallLogId)
- [Get SMS session details](/docs/api/rest/reference/phone/methods/#operation/smsSessionDetails)
- [Get call queue details](/docs/api/rest/reference/phone/methods/#operation/getACallQueue)
- [Download a phone recording transcript](/docs/api/rest/reference/phone/methods/#operation/phoneDownloadRecordingTranscript)
- [Get an SMS campaign](/docs/api/rest/reference/phone/methods/#operation/GetSMSCampaign)
- [List tracked locations](/docs/api/rest/reference/phone/methods/#operation/listTrackedLocations)
- [List provision templates](/docs/api/rest/reference/phone/methods/#operation/listAccountProvisionTemplate)
- [Get common area level outbound calling countries and regions](/docs/api/rest/reference/phone/methods/#operation/GetCommonAreaOutboundCallingCountriesAndRegions)
- [List Zoom Rooms under Zoom Phone license](/docs/api/rest/reference/phone/methods/#operation/listZoomRooms)
- [List an account's inbound blocked statistics](/docs/api/rest/reference/phone/methods/#operation/ListAccountLevelInboundBlockedStatistics)
- [List external contacts](/docs/api/rest/reference/phone/methods/#operation/listExternalContacts)
- [Get user's voicemails](/docs/api/rest/reference/phone/methods/#operation/phoneUserVoiceMails)
- [Get call history](/docs/api/rest/reference/phone/methods/#operation/getCallPath)
- [Download a phone voicemail](/docs/api/rest/reference/phone/methods/#operation/phoneDownloadVoicemailFile)
- [List an account's customized outbound caller ID phone numbers](/docs/api/rest/reference/phone/methods/#operation/listCustomizeOutboundCallerNumbers)
- [Get account voicemails](/docs/api/rest/reference/phone/methods/#operation/accountVoiceMails)
- [Get call handling settings](/docs/api/rest/reference/phone/methods/#operation/getCallHandling)
- [List real-time location for users](/docs/api/rest/reference/phone/methods/#operation/listUserRealtimeLocation)
- [Get monitoring group by ID](/docs/api/rest/reference/phone/methods/#operation/getMonitoringGroupById)
- [Get account's SMS sessions](/docs/api/rest/reference/phone/methods/#operation/accountSmsSession)
- [List user level outbound calling exception rules](/docs/api/rest/reference/phone/methods/#operation/listUserOutboundCallingExceptionRule)
- [Get an auto receptionist policy](/docs/api/rest/reference/phone/methods/#operation/getAutoReceptionistsPolicy)
- [Get billing account details](/docs/api/rest/reference/phone/methods/#operation/GetABillingAccount)
- [Download fax file](/docs/api/rest/reference/phone/methods/#operation/Downloadfaxfile)
- [List phone sites](/docs/api/rest/reference/phone/methods/#operation/listPhoneSites)
- [List users in a directory by site](/docs/api/rest/reference/phone/methods/#operation/ListUsersFromDirectoryBySite)
- [Get a shared line group](/docs/api/rest/reference/phone/methods/#operation/getASharedLineGroup)
- [Get a user's profile settings](/docs/api/rest/reference/phone/methods/#operation/phoneUserSettings)
- [Get a phone site setting](/docs/api/rest/reference/phone/methods/#operation/getSiteSettingForType)
- [Get operation logs report](/docs/api/rest/reference/phone/methods/#operation/getPSOperationLogs)
- [Get extension's fax logs](/docs/api/rest/reference/phone/methods/#operation/Getuser'sfaxlogs)
- [Get role information](/docs/api/rest/reference/phone/methods/#operation/getRoleInformation)
- [Get voicemail details](/docs/api/rest/reference/phone/methods/#operation/getVoicemailDetails)
- [List setting templates](/docs/api/rest/reference/phone/methods/#operation/listSettingTemplates)
- [Get an auto receptionist](/docs/api/rest/reference/phone/methods/#operation/getAutoReceptionistDetail)
- [Get call QoS](/docs/api/rest/reference/phone/methods/#operation/getCallQoS)
- [List opt statuses of phone numbers assigned to SMS campaign](/docs/api/rest/reference/phone/methods/#operation/getNumberCampaignOptStatus)
- [List emergency service locations](/docs/api/rest/reference/phone/methods/#operation/listLocations)
- [Get line key position and settings information](/docs/api/rest/reference/phone/methods/#operation/listLineKeySetting)
- [List updatable firmwares](/docs/api/rest/reference/phone/methods/#operation/ListFirmwares)
- [Get call log details](/docs/api/rest/reference/phone/methods/#operation/getCallLogDetails)
- [List account level outbound calling exception rules](/docs/api/rest/reference/phone/methods/#operation/listAccountOutboundCallingExceptionRule)
- [List real-time location for IP phones](/docs/api/rest/reference/phone/methods/#operation/listPhoneRealtimelocation)
- [Get blocked list details](/docs/api/rest/reference/phone/methods/#operation/getABlockedList)
- [List call logs](/docs/api/rest/reference/phone/methods/#operation/listCallLogsMetrics)
- [Get call element](/docs/api/rest/reference/phone/ma/#operation/getCallElement)
- [Get group phone settings](/docs/api/rest/reference/phone/methods/#operation/getGroupPhoneSettings)
- [List auto receptionists](/docs/api/rest/reference/phone/methods/#operation/listAutoReceptionists)
- [Get phone site details](/docs/api/rest/reference/phone/methods/#operation/getASite)
- [List an extension's inbound block rules](/docs/api/rest/reference/phone/methods/#operation/ListExtensionLevelInboundBlockRules)
- [Get a list of monitoring groups on an account](/docs/api/rest/reference/phone/methods/#operation/listMonitoringGroup)
- [List phone roles](/docs/api/rest/reference/phone/methods/#operation/ListPhoneRoles)
- [Get group policy details](/docs/api/rest/reference/phone/methods/#operation/GetGroupPolicyDetails)
- [List call pickup group members](/docs/api/rest/reference/phone/methods/#operation/listGCPMembers)
- [List common area level outbound calling exception rules](/docs/api/rest/reference/phone/methods/#operation/listCommonAreaOutboundCallingExceptionRule)
- [Get common area details](/docs/api/rest/reference/phone/methods/#operation/getACommonArea)
- [Download a phone recording](/docs/api/rest/reference/phone/methods/#operation/phoneDownloadRecordingFile)
- [Get site level outbound calling countries and regions](/docs/api/rest/reference/phone/methods/#operation/GetSiteOutboundCallingCountriesAndRegions)
- [Get user AI call summary detail](/docs/api/rest/reference/phone/methods/#operation/getUserAICallSummary)
- [Get auto receptionist IVR](/docs/api/rest/reference/phone/methods/#operation/getAutoReceptionistIVR)
- [Get account level outbound calling countries and regions](/docs/api/rest/reference/phone/methods/#operation/GetAccountOutboundCallingCountriesAndRegions)
- [List billing accounts](/docs/api/rest/reference/phone/methods/#operation/listBillingAccount)
- [Get account's call history](/docs/api/rest/reference/phone/ma/#operation/accountCallHistory)
- [List site level outbound calling exception rules](/docs/api/rest/reference/phone/methods/#operation/listSiteOutboundCallingExceptionRule)
- [Get fax log details](/docs/api/rest/reference/phone/methods/#operation/GetFaxLogDetails)
- [List users' phone numbers for a customized outbound caller ID](/docs/api/rest/reference/phone/methods/#operation/listUserCustomizeOutboundCallerNumbers)
- [Get setting template details](/docs/api/rest/reference/phone/methods/#operation/getSettingTemplate)
- [Get device details](/docs/api/rest/reference/phone/methods/#operation/getADevice)
- [List customized outbound caller ID phone numbers](/docs/api/rest/reference/phone/methods/#operation/listSiteCustomizeOutboundCallerNumbers)
- [Get user level outbound calling countries and regions](/docs/api/rest/reference/phone/methods/#operation/GetUserOutboundCallingCountriesAndRegions)
- [Get user voicemail details from a call log](/docs/api/rest/reference/phone/methods/#operation/getVoicemailDetailsByCallIdOrCallLogId)
- [List opt statuses of phone numbers assigned to SMS consent](/docs/api/rest/reference/phone/methods/#operation/getNumberConsentOptStatus)
- [List directory backup routing rules](/docs/api/rest/reference/phone/methods/#operation/listRoutingRule)
- [Get user policy details](/docs/api/rest/reference/phone/methods/#operation/GetUserPolicyDetails)
- [List carrier peering phone numbers](/docs/api/rest/reference/phone/methods/#operation/listCarrierPeeringPhoneNumbers)
- [Sync SMS by session ID](/docs/api/rest/reference/phone/methods/#operation/smsSessionSync)
- [List members in a role](/docs/api/rest/reference/phone/methods/#operation/ListRoleMembers)
- [Sync user's call history](/docs/api/rest/reference/phone/methods/#operation/syncUserCallHistory)
- [Get user's call history](/docs/api/rest/reference/phone/methods/#operation/phoneUserCallHistory)
- [Get fax charges usage report](/docs/api/rest/reference/phone/methods/#operation/Getfaxchargesusagereport)
- [List call queue members](/docs/api/rest/reference/phone/methods/#operation/listCallQueueMembers)
- [Get a user's profile](/docs/api/rest/reference/phone/methods/#operation/phoneUser)
- [List private directory members](/docs/api/rest/reference/phone/methods/#operation/listPrivateDirectoryMembers)
- [List an account's Zoom Phone settings](/docs/api/rest/reference/phone/methods/#operation/listZoomPhoneAccountSettings)
- [List audio items](/docs/api/rest/reference/phone/methods/#operation/ListAudioItems)
- [List call queue analytics](/docs/api/rest/reference/phone/ma/#operation/callqueueanalytics)
- [List call queues](/docs/api/rest/reference/phone/methods/#operation/listCallQueues)
- [List group call pickup objects](/docs/api/rest/reference/phone/methods/#operation/listGCP)
- [List shared line appearances](/docs/api/rest/reference/phone/methods/#operation/listSharedLineAppearances)
- [Get emergency service location details](/docs/api/rest/reference/phone/methods/#operation/getLocation)
- [Get call pickup group by ID](/docs/api/rest/reference/phone/methods/#operation/GetGCP)
- [List activation codes](/docs/api/rest/reference/phone/methods/#operation/listActivationCodes)
- [List phone users](/docs/api/rest/reference/phone/methods/#operation/listPhoneUsers)
- [Get call queue recordings](/docs/api/rest/reference/phone/methods/#operation/getCallQueueRecordings)
- [List Zoom Rooms without Zoom Phone assignment](/docs/api/rest/reference/phone/methods/#operation/listUnassignedZoomRooms)
- [List smartphones](/docs/api/rest/reference/phone/methods/#operation/ListSmartphones)
- [List nomadic emergency services users](/docs/api/rest/reference/phone/methods/#operation/listUserNomadicEmergencyServices)
- [Get phone account settings](/docs/api/rest/reference/phone/methods/#operation/phoneSetting)
- [List devices](/docs/api/rest/reference/phone/methods/#operation/listPhoneDevices)
- [List SMS campaigns](/docs/api/rest/reference/phone/methods/#operation/listAccountSMSCampaigns)
- [Get account's call logs](/docs/api/rest/reference/phone/methods/#operation/accountCallLogs)
- [List plan information](/docs/api/rest/reference/phone/methods/#operation/listPhonePlans)
- [Get alert setting details](/docs/api/rest/reference/phone/methods/#operation/GetAlertSettingDetails)
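
Account-wide reads such as "List phone users" can return more records than fit in one response. This is a minimal sketch of paging through them with a `phone:read:admin` token. The URL, the `page_size` and `next_page_token` parameters, and the `users` response field are assumptions to check against the linked page; `http_get` and `iter_phone_users` are hypothetical helpers.

```python
import json
from typing import Callable, Iterator
from urllib.parse import urlencode
from urllib.request import Request, urlopen

# Assumption: endpoint for "List phone users".
USERS_URL = "https://api.zoom.us/v2/phone/users"


def http_get(url: str, token: str) -> dict:
    """Hypothetical helper: send an authorized GET and decode the JSON body."""
    request = Request(url, headers={"Authorization": f"Bearer {token}"})
    with urlopen(request, timeout=30) as response:
        return json.load(response)


def iter_phone_users(
    token: str,
    get: Callable[[str, str], dict] = http_get,
    page_size: int = 100,
) -> Iterator[dict]:
    """Hypothetical helper: yield users page by page until no page token remains."""
    # Assumption: the page_size, next_page_token, and users names.
    params = {"page_size": page_size}
    while True:
        page = get(f"{USERS_URL}?{urlencode(params)}", token)
        yield from page.get("users", [])
        next_token = page.get("next_page_token")
        if not next_token:  # A missing or empty token ends the loop.
            return
        params["next_page_token"] = next_token
```

Passing `get` as a parameter lets a test substitute canned pages for the network call. A generator also avoids holding every user in memory at once.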

### phone:write

View and manage your phone information

**Associated APIs:**

- [Add an audio item for text-to-speech conversion](/docs/api/rest/reference/phone/methods/#operation/AddAnAudio)
- [Update user's calling plan](/docs/api/rest/reference/phone/methods/#operation/updateCallingPlan)
- [Unassign user's calling plan](/docs/api/rest/reference/phone/methods/#operation/unassignCallingPlan)
- [Delete a line key setting](/docs/api/rest/reference/phone/methods/#operation/DeleteLineKey)
- [Batch update device line key position](/docs/api/rest/reference/phone/methods/#operation/batchUpdateDeviceLineKeySetting)
- [Update voicemail read status](/docs/api/rest/reference/phone/methods/#operation/updateVoicemailReadStatus)
- [Delete a user's shared access setting](/docs/api/rest/reference/phone/methods/#operation/deleteUserSetting)
- [Add audio items](/docs/api/rest/reference/phone/methods/#operation/AddAudioItem)
- [Add phone numbers for users' customized outbound caller ID](/docs/api/rest/reference/phone/methods/#operation/addUserOutboundCallerNumbers)
- [Remove users' customized outbound caller ID phone numbers](/docs/api/rest/reference/phone/methods/#operation/deleteUserOutboundCallerNumbers)
- [Delete a user's call history](/docs/api/rest/reference/phone/methods/#operation/deleteUserCallHistory)
- [Update recording status](/docs/api/rest/reference/phone/methods/#operation/UpdateRecordingStatus)
- [Delete a user's call log](/docs/api/rest/reference/phone/methods/#operation/deleteCallLog)
- [Update auto delete field](/docs/api/rest/reference/phone/methods/#operation/UpdateAutoDeleteField)
- [Delete an audio item](/docs/api/rest/reference/phone/methods/#operation/DeleteAudioItem)
- [Add an extension's inbound block rule](/docs/api/rest/reference/phone/methods/#operation/AddExtensiontLevelInboundBlockRules)
- [Send fax](/docs/api/rest/reference/phone/methods/#operation/SendEFax)
- [Add a user's shared access setting](/docs/api/rest/reference/phone/methods/#operation/addUserSetting)
- [Post SMS message](/docs/api/rest/reference/phone/methods/#operation/postSmsMessage)
- [Unassign a phone number](/docs/api/rest/reference/phone/methods/#operation/UnassignPhoneNumber)
- [Delete a call recording](/docs/api/rest/reference/phone/methods/#operation/deleteCallRecording)
- [Update a user's shared access setting](/docs/api/rest/reference/phone/methods/#operation/updateUserSetting)
- [Delete a voicemail](/docs/api/rest/reference/phone/methods/#operation/deleteVoicemail)
- [Update a user's profile settings](/docs/api/rest/reference/phone/methods/#operation/updateUserSettings)
- [Upload fax file](/docs/api/rest/reference/phone/methods/#operation/UploadFaxFiles)
- [Delete an extension's inbound block rule](/docs/api/rest/reference/phone/methods/#operation/DeleteExtensiontLevelInboundBlockRules)
- [Batch update line key position and settings information](/docs/api/rest/reference/phone/methods/#operation/BatchUpdateLineKeySetting)
- [Update an audio item](/docs/api/rest/reference/phone/methods/#operation/UpdateAudioItem)
- [Update a user's profile](/docs/api/rest/reference/phone/methods/#operation/updateUserProfile)
- [Assign calling plan to a user](/docs/api/rest/reference/phone/methods/#operation/assignCallingPlan)
- [Assign a phone number to a user](/docs/api/rest/reference/phone/methods/#operation/assignPhoneNumber)
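
Because `phone:write` covers the authorizing user's own phone information, a call such as "Update a user's profile" would typically target that user. This is a minimal sketch that builds the request without sending it. The URL, the `PATCH` method, the `me` alias for the current user, and the `extension_number` field are assumptions to check against the linked page; `update_own_profile_request` is a hypothetical helper.

```python
import json
from urllib.request import Request

# Assumption: endpoint for "Update a user's profile", with "me" as the current user.
PROFILE_URL = "https://api.zoom.us/v2/phone/users/me"


def update_own_profile_request(token: str, changes: dict) -> Request:
    """Hypothetical helper: build a PATCH request carrying only the changed fields."""
    return Request(
        PROFILE_URL,
        data=json.dumps(changes).encode("utf-8"),  # Request bodies must be bytes.
        headers={
            "Authorization": f"Bearer {token}",
            "Content-Type": "application/json",
        },
        method="PATCH",  # Assumption: the API accepts a partial update.
    )


# Placeholder token; the field name and value are assumptions for illustration.
request = update_own_profile_request("ACCESS_TOKEN", {"extension_number": "1001"})
```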

### phone:write:admin

View and manage all users' phone information
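
Some write APIs, such as "Send fax", are listed under both `phone:write` and `phone:write:admin`, while others, such as "Create a call queue", are not listed under `phone:write`. This is a minimal sketch of picking the narrower scope, assuming the admin scope is needed whenever an app acts on other users. The operation IDs come from the links on this page, the sets are a small sample rather than the full lists, and `narrowest_write_scope` is a hypothetical helper.

```python
# Sample of operation IDs listed under both write scopes (not exhaustive).
USER_OR_ADMIN_OPS = {"SendEFax", "UnassignPhoneNumber", "updateVoicemailReadStatus"}
# Sample of operation IDs listed under phone:write:admin but not phone:write.
ADMIN_ONLY_OPS = {"createCallQueue", "createASharedLineGroup"}


def narrowest_write_scope(operation_id: str, acts_on_other_users: bool) -> str:
    """Hypothetical helper: return the narrower write scope for an operation."""
    if operation_id in ADMIN_ONLY_OPS:
        return "phone:write:admin"
    if operation_id in USER_OR_ADMIN_OPS:
        # Assumption: acting on another user's data requires the admin scope.
        return "phone:write:admin" if acts_on_other_users else "phone:write"
    raise KeyError(f"operation not in the sample: {operation_id}")


scope = narrowest_write_scope("SendEFax", acts_on_other_users=False)
```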

**Associated APIs:**

- [Unassign a phone number](/docs/api/rest/reference/phone/methods/#operation/UnassignPhoneNumber)
- [Create a shared line group](/docs/api/rest/reference/phone/methods/#operation/createASharedLineGroup)
- [Send fax](/docs/api/rest/reference/phone/methods/#operation/SendEFax)
- [Update site level outbound calling exception rule](/docs/api/rest/reference/phone/methods/#operation/UpdateSiteOutboundCallingExceptionRule)
- [Delete an emergency address](/docs/api/rest/reference/phone/methods/#operation/deleteEmergencyAddress)
- [Batch add emergency service locations](/docs/api/rest/reference/phone/methods/#operation/batchAddLocations)
- [Update site level outbound calling countries or regions](/docs/api/rest/reference/phone/methods/#operation/UpdateSiteOutboundCallingCountriesOrRegions)
- [Delete a phone number](/docs/api/rest/reference/phone/methods/#operation/deleteCRPhoneNumber)
- [Update auto delete field](/docs/api/rest/reference/phone/methods/#operation/UpdateAutoDeleteField)
- [Remove users' customized outbound caller ID phone numbers](/docs/api/rest/reference/phone/methods/#operation/deleteUserOutboundCallerNumbers)
- [Update a Zoom Room under Zoom Phone license](/docs/api/rest/reference/phone/methods/#operation/updateZoomRoom)
- [Delete a monitoring group](/docs/api/rest/reference/phone/methods/#operation/deleteMonitoringGroup)
- [Delete common area setting](/docs/api/rest/reference/phone/methods/#operation/deleteCommonAreaSetting)
- [Generate activation codes for common areas](/docs/api/rest/reference/phone/methods/#operation/Generateactivationcodesforcommonareas)
- [Batch update device line key position](/docs/api/rest/reference/phone/methods/#operation/batchUpdateDeviceLineKeySetting)
- [Add an account's inbound block rule](/docs/api/rest/reference/phone/methods/#operation/AddAccountLevelInboundBlockRules)
- [Unassign an entity from the device](/docs/api/rest/reference/phone/methods/#operation/deleteExtensionFromADevice)
- [Remove peering phone numbers](/docs/api/rest/reference/phone/methods/#operation/deletePeeringPhoneNumbers)
- [Add a setting template](/docs/api/rest/reference/phone/methods/#operation/addSettingTemplate)
- [Delete members in a role](/docs/api/rest/reference/phone/methods/#operation/DelRoleMembers)
- [Delete a user's shared access setting](/docs/api/rest/reference/phone/methods/#operation/deleteUserSetting)
- [Assign calling plans to a Zoom Room](/docs/api/rest/reference/phone/methods/#operation/assignCallingPlanToRoom)
- [Batch update line key position and settings information](/docs/api/rest/reference/phone/methods/#operation/BatchUpdateLineKeySetting)
- [Add a provision template](/docs/api/rest/reference/phone/methods/#operation/addProvisionTemplate)
- [Delete a device](/docs/api/rest/reference/phone/methods/#operation/deleteADevice)
- [Remove customized outbound caller ID phone numbers](/docs/api/rest/reference/phone/methods/#operation/deleteSiteOutboundCallerNumbers)
- [Update an alert setting](/docs/api/rest/reference/phone/methods/#operation/UpdateAnAlertSetting)
- [Delete a policy subsetting](/docs/api/rest/reference/phone/methods/#operation/DeletePolicy)
- [Delete phone role targets](/docs/api/rest/reference/phone/ma/#operation/DeletePhoneRoleTargets)
- [Update opt statuses of phone numbers assigned to SMS campaign](/docs/api/rest/reference/phone/methods/#operation/updateNumberCampaignOptStatus)
- [Update a provision template](/docs/api/rest/reference/phone/methods/#operation/updateProvisionTemplate)
- [Add BYOC phone numbers](/docs/api/rest/reference/phone/methods/#operation/addBYOCNumber)
- [Update the site setting](/docs/api/rest/reference/phone/methods/#operation/updateSiteSetting)
- [Add members to a monitoring group](/docs/api/rest/reference/phone/methods/#operation/addMembers)
- [Add common area level outbound calling exception rule](/docs/api/rest/reference/phone/methods/#operation/AddCommonAreaOutboundCallingExceptionRule)
- [Update common area level outbound calling countries or regions](/docs/api/rest/reference/phone/methods/#operation/UpdateCommonAreaOutboundCallingCountriesOrRegions)
- [Update Recording Status](/docs/api/rest/reference/phone/methods/#operation/UpdateRecordingStatus)
- [Assign phone numbers](/docs/api/rest/reference/phone/methods/#operation/assignPhoneNumbersSLG)
- [Add members to a call pickup group](/docs/api/rest/reference/phone/methods/#operation/addGCPMembers)
- [Remove a member from a monitoring group](/docs/api/rest/reference/phone/methods/#operation/removeMember)
- [Delete an audio item](/docs/api/rest/reference/phone/methods/#operation/DeleteAudioItem)
- [Add members to a call queue](/docs/api/rest/reference/phone/methods/#operation/addMembersToCallQueue)
- [Delete an emergency location](/docs/api/rest/reference/phone/methods/#operation/deleteLocation)
- [Update a setting template](/docs/api/rest/reference/phone/methods/#operation/updateSettingTemplate)
- [Add peering phone numbers](/docs/api/rest/reference/phone/methods/#operation/addPeeringPhoneNumbers)
- [Update common area level outbound calling exception rule](/docs/api/rest/reference/phone/methods/#operation/UpdateCommonAreaOutboundCallingExceptionRule)
- [Delete an external contact](/docs/api/rest/reference/phone/methods/#operation/deleteAExternalContact)
- [Remove a phone number from a Zoom Room](/docs/api/rest/reference/phone/methods/#operation/UnassignPhoneNumberFromZoomRoom)
- [Update user level outbound calling countries or regions](/docs/api/rest/reference/phone/methods/#operation/UpdateUserOutboundCallingCountriesOrRegions)
- [Update Voicemail Read Status](/docs/api/rest/reference/phone/methods/#operation/updateVoicemailReadStatus)
- [Create a call queue](/docs/api/rest/reference/phone/methods/#operation/createCallQueue)
- [Unassign a member](/docs/api/rest/reference/phone/methods/#operation/unassignMemberFromCallQueue)
- [Update user level outbound calling exception rule](/docs/api/rest/reference/phone/methods/#operation/UpdateUserOutboundCallingExceptionRule)
- [Update a user's profile](/docs/api/rest/reference/phone/methods/#operation/updateUserProfile)
- [Create a monitoring group](/docs/api/rest/reference/phone/methods/#operation/createMonitoringGroup)
- [Add a user's shared access setting](/docs/api/rest/reference/phone/methods/#operation/addUserSetting)
- [Delete users from a directory](/docs/api/rest/reference/phone/methods/#operation/DeleteUsersFromDirectory)
- [Add members to a shared line group](/docs/api/rest/reference/phone/methods/#operation/addMembersToSharedLineGroup)
- [Add a call handling setting](/docs/api/rest/reference/phone/methods/#operation/addCallHandling)
- [Delete a voicemail](/docs/api/rest/reference/phone/methods/#operation/deleteVoicemail)
- [Update user policy](/docs/api/rest/reference/phone/methods/#operation/updateUserPolicy)
- [Unassign a calling plan from the common area](/docs/api/rest/reference/phone/methods/#operation/unassignCallingPlansFromCommonArea)
- [Mark a phone number as blocked for all extensions](/docs/api/rest/reference/phone/methods/#operation/MarkPhoneNumberAsBlockedForAllExtensions)
- [Update the group call pickup information](/docs/api/rest/reference/phone/methods/#operation/updateGCP)
- [Add an audio item for text-to-speech conversion](/docs/api/rest/reference/phone/methods/#operation/AddAnAudio)
- [Delete a site setting](/docs/api/rest/reference/phone/methods/#operation/deleteSiteSetting)
- [Update a shared line group](/docs/api/rest/reference/phone/methods/#operation/updateASharedLineGroup)
- [Update phone account settings](/docs/api/rest/reference/phone/methods/#operation/updatePhoneSettings)
- [Update account level outbound calling countries or regions](/docs/api/rest/reference/phone/methods/#operation/UpdateAccountOutboundCallingCountriesOrRegions)
- [Update phone site details](/docs/api/rest/reference/phone/methods/#operation/updateSiteDetails)
- [Update peering phone numbers](/docs/api/rest/reference/phone/methods/#operation/updatePeeringPhoneNumbers)
- [Delete a shared line group](/docs/api/rest/reference/phone/methods/#operation/deleteASharedLineGroup)
- [Update a blocked list](/docs/api/rest/reference/phone/methods/#operation/updateBlockedList)
- [Batch add users](/docs/api/rest/reference/phone/methods/#operation/batchAddUsers)
- [Add a policy subsetting to a call queue](/docs/api/rest/reference/phone/methods/#operation/addCQPolicySubSetting)
- [Update a policy subsetting](/docs/api/rest/reference/phone/methods/#operation/updatePolicy)
- [Delete firmware update rule](/docs/api/rest/reference/phone/methods/#operation/DeleteFirmwareUpdateRule)
- [Update an audio item](/docs/api/rest/reference/phone/methods/#operation/UpdateAudioItem)
- [Reboot a desk phone](/docs/api/rest/reference/phone/methods/#operation/rebootPhoneDevice)
- [Add phone numbers for an account's customized outbound caller ID](/docs/api/rest/reference/phone/methods/#operation/addOutboundCallerNumbers)
- [Delete a call recording](/docs/api/rest/reference/phone/methods/#operation/deleteCallRecording)
- [Remove a Zoom Room from a Zoom Phone account](/docs/api/rest/reference/phone/methods/#operation/RemoveZoomRoom)
- [Activate phone numbers](/docs/api/rest/reference/phone/methods/#operation/activeCRPhoneNumbers)
- [Add members to roles](/docs/api/rest/reference/phone/methods/#operation/AddRoleMembers)
- [Delete a common area](/docs/api/rest/reference/phone/methods/#operation/deleteCommonArea)
- [Add phone role targets](/docs/api/rest/reference/phone/methods/#operation/AddPhoneRoleTargets)
- [Add a client code to a call log](/docs/api/rest/reference/phone/methods/#operation/addClientCodeToCallLog)
- [Unassign phone numbers from common area](/docs/api/rest/reference/phone/methods/#operation/unassignPhoneNumbersFromCommonArea)
- [Update group policy](/docs/api/rest/reference/phone/methods/#operation/updateGroupPolicy)
- [Unassign a member from a shared line group](/docs/api/rest/reference/phone/methods/#operation/deleteAMemberSLG)
- [Update a phone number](/docs/api/rest/reference/phone/methods/#operation/updatePhoneNumberDetails)
- [Add a device](/docs/api/rest/reference/phone/methods/#operation/addPhoneDevice)
- [Unassign members from a shared line group](/docs/api/rest/reference/phone/methods/#operation/deleteMembersOfSLG)
- [Add audio items](/docs/api/rest/reference/phone/methods/#operation/AddAudioItem)
- [Remove a member from a private directory](/docs/api/rest/reference/phone/methods/#operation/removeAMemberFromAPrivateDirectory)
- [Delete phone numbers for an account's customized outbound caller ID](/docs/api/rest/reference/phone/methods/#operation/deleteOutboundCallerNumbers)
- [Assign a phone number to SMS campaign](/docs/api/rest/reference/phone/methods/#operation/assignCampaignPhoneNumbers)
- [Add an emergency address](/docs/api/rest/reference/phone/methods/#operation/addEmergencyAddress)
- [Add directory backup routing rule](/docs/api/rest/reference/phone/methods/#operation/addRoutingRule)
- [Unassign all phone numbers](/docs/api/rest/reference/phone/methods/#operation/unassignAPhoneNumCallQueue)
- [Update common area](/docs/api/rest/reference/phone/methods/#operation/updateCommonArea)
- [Update account level outbound calling exception rule](/docs/api/rest/reference/phone/methods/#operation/UpdateAccountOutboundCallingExceptionRule)
- [Delete site level outbound calling exception rule](/docs/api/rest/reference/phone/methods/#operation/deleteSiteOutboundCallingExceptionRule)
- [Update a site's unassigned phone numbers](/docs/api/rest/reference/phone/methods/#operation/updateSiteForUnassignedPhoneNumbers)
- [Update an account's inbound block rule](/docs/api/rest/reference/phone/methods/#operation/UpdateAccountLevelInboundBlockRule)
- [Delete a user's call log](/docs/api/rest/reference/phone/methods/#operation/deleteCallLog)
- [Delete a provision template](/docs/api/rest/reference/phone/methods/#operation/deleteProvisionTemplate)
- [Update directory backup routing rule](/docs/api/rest/reference/phone/methods/#operation/updateRoutingRule)
- [Add account level outbound calling exception rule](/docs/api/rest/reference/phone/methods/#operation/AddAccountOutboundCallingExceptionRule)
- [Add an external contact](/docs/api/rest/reference/phone/methods/#operation/addExternalContact)
- [Update an auto receptionist policy](/docs/api/rest/reference/phone/methods/#operation/updateAutoReceptionistPolicy)
- [Create phone numbers](/docs/api/rest/reference/phone/methods/#operation/createCRPhoneNumbers)
- [Assign numbers to a call queue](/docs/api/rest/reference/phone/methods/#operation/assignPhoneToCallQueue)
- [Update a shared line group policy](/docs/api/rest/reference/phone/methods/#operation/updateSharedLineGroupPolicy)
- [Add a policy setting to a shared line group](/docs/api/rest/reference/phone/methods/#operation/addSLGPolicySubSetting)
- [Update emergency service location](/docs/api/rest/reference/phone/methods/#operation/updateLocation)
- [Add a common area](/docs/api/rest/reference/phone/methods/#operation/addCommonArea)
- [Unassign user's calling plan](/docs/api/rest/reference/phone/methods/#operation/unassignCallingPlan)
- [Assign calling plan to a user](/docs/api/rest/reference/phone/methods/#operation/assignCallingPlan)
- [Update a user's shared access setting](/docs/api/rest/reference/phone/methods/#operation/updateUserSetting)
- [Delete an account's inbound blocked statistics](/docs/api/rest/reference/phone/methods/#operation/DeleteAccountLevelInboundBlockedStatistics)
- [Assign an entity to a device](/docs/api/rest/reference/phone/methods/#operation/addExtensionsToADevice)
- [Create a blocked list](/docs/api/rest/reference/phone/methods/#operation/addAnumberToBlockedList)
- [Update a phone role](/docs/api/rest/reference/phone/methods/#operation/UpdatePhoneRole)
- [Delete a phone site](/docs/api/rest/reference/phone/methods/#operation/deletePhoneSite)
- [Delete an alert setting](/docs/api/rest/reference/phone/methods/#operation/DeleteAnAlertSetting)
- [Add customized outbound caller ID phone numbers](/docs/api/rest/reference/phone/methods/#operation/addSiteOutboundCallerNumbers)
- [Delete an account's inbound block rule](/docs/api/rest/reference/phone/methods/#operation/DeleteAccountLevelInboundBlockRules)
- [Update a call handling setting](/docs/api/rest/reference/phone/methods/#operation/updateCallHandling)
- [Create a phone site](/docs/api/rest/reference/phone/methods/#operation/createPhoneSite)
- [Remove all monitors or monitored members from a monitoring group](/docs/api/rest/reference/phone/methods/#operation/removeMembers)
- [Remove members from call pickup group](/docs/api/rest/reference/phone/methods/#operation/removeGCPMembers)
- [Update a device](/docs/api/rest/reference/phone/methods/#operation/updateADevice)
- [Add a client code to a call history](/docs/api/rest/reference/phone/methods/#operation/addClientCodeToCallHistory)
- [Update common area PIN code](/docs/api/rest/reference/phone/methods/#operation/UpdateCommonAreaPinCode)
- [Add an extension's inbound block rule](/docs/api/rest/reference/phone/methods/#operation/AddExtensiontLevelInboundBlockRules)
- [Add common area setting](/docs/api/rest/reference/phone/methods/#operation/AddCommonAreaSetting)
- [Add a site setting](/docs/api/rest/reference/phone/methods/#operation/addSiteSetting)
- [Add users to a directory](/docs/api/rest/reference/phone/methods/#operation/AddUsersToDirectory)
- [Remove a calling plan from a Zoom Room](/docs/api/rest/reference/phone/methods/#operation/unassignCallingPlanFromRoom)
- [Update multiple users' properties in batch](/docs/api/rest/reference/phone/methods/#operation/updateUsersPropertiesInBatch)
- [Update a monitoring group](/docs/api/rest/reference/phone/methods/#operation/updateMonitoringGroup)
- [Delete a blocked list](/docs/api/rest/reference/phone/methods/#operation/deleteABlockedList)
- [Add an alert setting](/docs/api/rest/reference/phone/methods/#operation/AddAnAlertSetting)
- [Assign phone numbers to a Zoom Room](/docs/api/rest/reference/phone/methods/#operation/assignPhoneNumberToZoomRoom)
- [Delete unassigned phone numbers](/docs/api/rest/reference/phone/methods/#operation/deleteUnassignedPhoneNumbers)
- [Update a private directory member](/docs/api/rest/reference/phone/methods/#operation/updateAPrivateDirectoryMember)
- [Delete directory backup routing rule](/docs/api/rest/reference/phone/methods/#operation/deleteRoutingRule)
- [Assign a phone number to a user](/docs/api/rest/reference/phone/methods/#operation/assignPhoneNumber)
- [Delete a phone role](/docs/api/rest/reference/phone/methods/#operation/DeletePhoneRole)
- [Post SMS message](/docs/api/rest/reference/phone/methods/#operation/postSmsMessage)
- [Delete an extension's inbound block rule](/docs/api/rest/reference/phone/methods/#operation/DeleteExtensiontLevelInboundBlockRules)
- [Delete a non-primary auto receptionist](/docs/api/rest/reference/phone/methods/#operation/deleteAutoReceptionist)
- [Sync desk phones](/docs/api/rest/reference/phone/methods/#operation/syncPhoneDevice)
- [Update an emergency address](/docs/api/rest/reference/phone/methods/#operation/updateEmergencyAddress)
- [Update an auto receptionist](/docs/api/rest/reference/phone/methods/#operation/updateAutoReceptionist)
- [Update a shared line group (SLG) policy setting](/docs/api/rest/reference/phone/methods/#operation/updateSLGPolicySubSetting)
- [Update account policy](/docs/api/rest/reference/phone/methods/#operation/updateAccountPolicy)
- [Add a policy subsetting](/docs/api/rest/reference/phone/methods/#operation/AddPolicy)
- [Delete a line key setting](/docs/api/rest/reference/phone/methods/#operation/DeleteLineKey)
- [Delete account level outbound calling exception rule](/docs/api/rest/reference/phone/methods/#operation/deleteAccountOutboundCallingExceptionRule)
- [Add site level outbound calling exception rule](/docs/api/rest/reference/phone/methods/#operation/AddSiteOutboundCallingExceptionRule)
- [Delete a user's call history](/docs/api/rest/reference/phone/methods/#operation/deleteUserCallHistory)
- [Apply template to common areas](/docs/api/rest/reference/phone/methods/#operation/ApplyTemplatetoCommonAreas)
- [Delete group call pickup objects](/docs/api/rest/reference/phone/methods/#operation/deleteGCP)
- [Add an auto receptionist](/docs/api/rest/reference/phone/methods/#operation/addAutoReceptionist)
- [Duplicate a phone role](/docs/api/rest/reference/phone/methods/#operation/DuplicatePhoneRole)
- [Add phone numbers for users' customized outbound caller ID](/docs/api/rest/reference/phone/methods/#operation/addUserOutboundCallerNumbers)
- [Delete a call handling setting](/docs/api/rest/reference/phone/methods/#operation/deleteCallHandling)
- [Upload fax file](/docs/api/rest/reference/phone/methods/#operation/UploadFaxFiles)
- [Update provision template of a device](/docs/api/rest/reference/phone/methods/#operation/updateProvisionTemplateToDevice)
- [Delete common area level outbound calling exception rule](/docs/api/rest/reference/phone/methods/#operation/deleteCommonAreaOutboundCallingExceptionRule)
- [Assign calling plans to a common area](/docs/api/rest/reference/phone/methods/#operation/assignCallingPlansToCommonArea)
- [Delete users from a directory of a site](/docs/api/rest/reference/phone/methods/#operation/DeleteUsersFromDirectoryBySite)
- [Add a group call pickup object](/docs/api/rest/reference/phone/methods/#operation/addGCP)
- [Add members to a private directory](/docs/api/rest/reference/phone/methods/#operation/addMembersToAPrivateDirectory)
- [Unassign all members](/docs/api/rest/reference/phone/methods/#operation/unassignAllMembers)
- [Add users to a directory of a site](/docs/api/rest/reference/phone/methods/#operation/AddUsersToDirectoryBySite)
- [Update firmware update rule](/docs/api/rest/reference/phone/methods/#operation/UpdateFirmwareRule)
- [Add user level outbound calling exception rule](/docs/api/rest/reference/phone/methods/#operation/AddUserOutboundCallingExceptionRule)
- [Delete user level outbound calling exception rule](/docs/api/rest/reference/phone/methods/#operation/deleteUserOutboundCallingExceptionRule)
- [Assign phone numbers to a common area](/docs/api/rest/reference/phone/methods/#operation/assignPhoneNumbersToCommonArea)
- [Add a firmware update rule](/docs/api/rest/reference/phone/methods/#operation/AddFirmwareRule)
- [Update common area setting](/docs/api/rest/reference/phone/methods/#operation/UpdateCommonAreaSetting)
- [Update call queue details](/docs/api/rest/reference/phone/methods/#operation/updateCallQueue)
- [Add a Zoom Room to a Zoom Phone](/docs/api/rest/reference/phone/methods/#operation/addZoomRoom)
- [Update external contact](/docs/api/rest/reference/phone/methods/#operation/updateExternalContact)
- [Add an emergency service location](/docs/api/rest/reference/phone/methods/#operation/addLocation)
- [Delete a call queue](/docs/api/rest/reference/phone/methods/#operation/deleteACallQueue)
- [Delete a call queue (CQ) policy setting](/docs/api/rest/reference/phone/methods/#operation/removeCQPolicySubSetting)
- [Update user's calling plan](/docs/api/rest/reference/phone/methods/#operation/updateCallingPlan)
- [Update a user's profile settings](/docs/api/rest/reference/phone/methods/#operation/updateUserSettings)
- [Update auto receptionist IVR](/docs/api/rest/reference/phone/methods/#operation/updateAutoReceptionistIVR)
- [Delete a shared line group (SLG) policy setting](/docs/api/rest/reference/phone/methods/#operation/removeSLGPolicySubSetting)
- [Update a call queue's policy subsetting](/docs/api/rest/reference/phone/methods/#operation/updateCQPolicySubSetting)

### phone_call_log:master

View and manage all sub accounts' call logs

**Associated APIs:**

- [Get user's call logs](/docs/api/rest/reference/phone/ma/#operation/phoneUserCallLogs)
- [Get account's call logs](/docs/api/rest/reference/phone/ma/#operation/accountCallLogs)
- [Get call log details](/docs/api/rest/reference/phone/ma/#operation/getCallLogDetails)
- [Delete a user's call log](/docs/api/rest/reference/phone/ma/#operation/deleteCallLog)
- [Delete a user's call history](/docs/api/rest/reference/phone/ma/#operation/deleteUserCallHistory)

### phone_call_log:read

View your call history information

**Associated APIs:**

- [Get user's call history](/docs/api/rest/reference/phone/ma/#operation/phoneUserCallHistory)
- [Get user's call logs](/docs/api/rest/reference/phone/methods/#operation/phoneUserCallLogs)
- [Get call element](/docs/api/rest/reference/phone/methods/#operation/getCallElement)
- [Get call history detail](/docs/api/rest/reference/phone/methods/#operation/getCallHistoryDetail)
- [Get call log details](/docs/api/rest/reference/phone/methods/#operation/getCallLogDetails)

### phone_call_log:read:admin

View all users' call history information

**Associated APIs:**

- [Get account's call history](/docs/api/rest/reference/phone/methods/#operation/accountCallHistory)
- [Get call log details](/docs/api/rest/reference/phone/methods/#operation/getCallLogDetails)
- [Get call history detail](/docs/api/rest/reference/phone/methods/#operation/getCallHistoryDetail)
- [Get user's call logs](/docs/api/rest/reference/phone/methods/#operation/phoneUserCallLogs)
- [Get call element](/docs/api/rest/reference/phone/ma/#operation/getCallElement)
- [Get account's call logs](/docs/api/rest/reference/phone/methods/#operation/accountCallLogs)
- [Get call history](/docs/api/rest/reference/phone/ma/#operation/getCallPath)

### phone_call_log:write

View and manage your call log information

**Associated APIs:**

- [Delete a user's call log](/docs/api/rest/reference/phone/methods/#operation/deleteCallLog)
- [Delete a user's call history](/docs/api/rest/reference/phone/methods/#operation/deleteUserCallHistory)

### phone_call_log:write:admin

View and manage all users' call log information

**Associated APIs:**

- [Delete a user's call log](/docs/api/rest/reference/phone/methods/#operation/deleteCallLog)
- [Delete a user's call history](/docs/api/rest/reference/phone/methods/#operation/deleteUserCallHistory)
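
The `phone_call_log` lists overlap: several scopes grant the same operation. A minimal sketch of checking a token against them, using operation IDs and scope names from these lists. The `can_call` helper is hypothetical, the space-separated format of the granted scope string is an assumption based on OAuth 2.0 convention, and other scope families may also grant these operations.

```python
# Operation IDs mapped to the phone_call_log scopes that list them (a subset).
CALL_LOG_SCOPES = {
    "accountCallHistory": {"phone_call_log:read:admin"},
    "phoneUserCallLogs": {
        "phone_call_log:master",
        "phone_call_log:read",
        "phone_call_log:read:admin",
    },
    "deleteCallLog": {
        "phone_call_log:master",
        "phone_call_log:write",
        "phone_call_log:write:admin",
    },
}


def can_call(operation: str, granted: str) -> bool:
    """Hypothetical helper: True if any granted scope lists the operation."""
    # Assumption: `granted` is a space-separated scope string.
    return bool(CALL_LOG_SCOPES[operation] & set(granted.split()))
```

For example, `can_call("deleteCallLog", "phone_call_log:read")` returns `False`, because no read scope lists the delete operation.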

### phone_peering:master

View and manage sub accounts' E.164 numbers sent via the peering API

**Associated APIs:**

- [List peering phone numbers](/docs/api/rest/reference/phone/ma/#operation/listPeeringPhoneNumbers)
- [Add peering phone numbers](/docs/api/rest/reference/phone/ma/#operation/addPeeringPhoneNumbers)
- [Remove peering phone numbers](/docs/api/rest/reference/phone/ma/#operation/deletePeeringPhoneNumbers)
- [Update peering phone numbers](/docs/api/rest/reference/phone/ma/#operation/updatePeeringPhoneNumbers)
- [List carrier peering phone numbers](/docs/api/rest/reference/phone/ma/#operation/listCarrierPeeringPhoneNumbers)

### phone_peering:read:admin

View the E.164 numbers sent via the peering API

**Associated APIs:**

- [List ported numbers](/docs/api/rest/reference/phone/methods/#operation/listPortedNumbers)
- [Get ported numbers details](/docs/api/rest/reference/phone/methods/#operation/getPortedNumbersDetails)
- [List peering phone numbers](/docs/api/rest/reference/phone/methods/#operation/listPeeringPhoneNumbers)
- [List carrier peering phone numbers](/docs/api/rest/reference/phone/methods/#operation/listCarrierPeeringPhoneNumbers)

### phone_peering:write:admin

View and manage the E.164 numbers sent via the peering API

**Associated APIs:**

- [Update peering phone numbers](/docs/api/rest/reference/phone/methods/#operation/updatePeeringPhoneNumbers)
- [Remove peering phone numbers](/docs/api/rest/reference/phone/methods/#operation/deletePeeringPhoneNumbers)
- [Add peering phone numbers](/docs/api/rest/reference/phone/methods/#operation/addPeeringPhoneNumbers)
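
The peering scopes cover numbers in E.164 format: at most 15 digits, starting with a country code. A minimal sketch of a client-side format check before adding or updating numbers. The `is_e164` helper is hypothetical.

```python
import re

# A "+", a non-zero first digit, then 1 to 14 more digits (15 digits at most).
E164_PATTERN = re.compile(r"\+[1-9][0-9]{1,14}")


def is_e164(number: str) -> bool:
    """Hypothetical helper: check E.164 syntax only, not whether the number exists."""
    return E164_PATTERN.fullmatch(number) is not None
```

The check rejects spaces, dashes, and parentheses, so strip display formatting from numbers first.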

### phone_recording:master

View and manage sub accounts' call recording information

**Associated APIs:**

- [Get user's recordings](/docs/api/rest/reference/phone/ma/#operation/phoneUserRecordings)
- [Download a phone recording transcript](/docs/api/rest/reference/phone/ma/#operation/phoneDownloadRecordingTranscript)
- [Get call recordings](/docs/api/rest/reference/phone/ma/#operation/getPhoneRecordings)
- [Get recording by call ID](/docs/api/rest/reference/phone/ma/#operation/getPhoneRecordingsByCallIdOrCallLogId)
- [Download a phone recording](/docs/api/rest/reference/phone/ma/#operation/phoneDownloadRecordingFile)

### phone_recording:read

View your call recording information

**Associated APIs:**

- [Get user's recordings](/docs/api/rest/reference/phone/methods/#operation/phoneUserRecordings)
- [Download a phone recording](/docs/api/rest/reference/phone/methods/#operation/phoneDownloadRecordingFile)
- [Get recording by call ID](/docs/api/rest/reference/phone/methods/#operation/getPhoneRecordingsByCallIdOrCallLogId)
- [Download a phone recording transcript](/docs/api/rest/reference/phone/methods/#operation/phoneDownloadRecordingTranscript)

### phone_recording:read:admin

View all users' recording information

**Associated APIs:**

- [Download a phone recording transcript](/docs/api/rest/reference/phone/methods/#operation/phoneDownloadRecordingTranscript)
- [Get call recordings](/docs/api/rest/reference/phone/methods/#operation/getPhoneRecordings)
- [Get meeting recordings](/docs/api/rest/reference/zoom-api/methods/#operation/recordingGet)
- [Download a phone recording](/docs/api/rest/reference/phone/methods/#operation/phoneDownloadRecordingFile)
- [Get recording by call ID](/docs/api/rest/reference/phone/methods/#operation/getPhoneRecordingsByCallIdOrCallLogId)
- [Get user's recordings](/docs/api/rest/reference/phone/methods/#operation/phoneUserRecordings)
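
Both `phone_recording:read` and `phone_recording:read:admin` list "Get user's recordings", but only the admin scope covers all users. A minimal sketch of building (not sending) that request with this distinction applied. The base URL, the endpoint path, the `me` alias for the token's own user, and the helper name are assumptions to verify against the linked API reference.

```python
from urllib.parse import quote
from urllib.request import Request

API_BASE = "https://api.zoom.us/v2"  # Assumption: REST API base URL.


def user_recordings_request(token: str, granted: set, user_id: str = "me") -> Request:
    """Hypothetical helper: build a GET request for one user's call recordings."""
    # Reading another user's recordings needs the admin-level scope.
    if user_id != "me" and "phone_recording:read:admin" not in granted:
        raise PermissionError("phone_recording:read:admin is required for other users")
    # Assumption: endpoint path. The user ID is percent-encoded for the URL.
    url = f"{API_BASE}/phone/users/{quote(user_id, safe='')}/recordings"
    return Request(url, headers={"Authorization": f"Bearer {token}"})
```

Pass the returned object to `urllib.request.urlopen` to send it.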

### phone_recording:write

View and manage your call recording information

**Associated APIs:**

- [Delete a call recording](/docs/api/rest/reference/phone/methods/#operation/deleteCallRecording)
- [Update Auto Delete Field](/docs/api/rest/reference/phone/methods/#operation/UpdateAutoDeleteField)
- [Update Recording Status](/docs/api/rest/reference/phone/methods/#operation/UpdateRecordingStatus)

### phone_recording:write:admin

View and manage all users' call recording information

**Associated APIs:**

- [Update Auto Delete Field](/docs/api/rest/reference/phone/methods/#operation/UpdateAutoDeleteField)
- [Delete a call recording](/docs/api/rest/reference/phone/methods/#operation/deleteCallRecording)
- [Update Recording Status](/docs/api/rest/reference/phone/methods/#operation/UpdateRecordingStatus)

### phone_sms:master

View and manage all sub accounts' Zoom Phone SMS information

**Associated APIs:**

- [Get user's SMS sessions](/docs/api/rest/reference/phone/ma/#operation/userSmsSession)
- [Get account's SMS sessions](/docs/api/rest/reference/phone/ma/#operation/accountSmsSession)
- [Get SMS by message ID](/docs/api/rest/reference/phone/ma/#operation/smsByMessageId)
- [Get SMS session details](/docs/api/rest/reference/phone/ma/#operation/smsSessionDetails)

### phone_sms:read

View your Zoom Phone SMS information

**Associated APIs:**

- [Get SMS by message ID](/docs/api/rest/reference/phone/methods/#operation/smsByMessageId)
- [Get user's SMS sessions](/docs/api/rest/reference/phone/methods/#operation/userSmsSession)
- [List user's SMS sessions in descending order](/docs/api/rest/reference/phone/methods/#operation/GetSmsSessions)
- [Sync SMS by session ID](/docs/api/rest/reference/phone/methods/#operation/smsSessionSync)
- [Get account's SMS sessions](/docs/api/rest/reference/phone/methods/#operation/accountSmsSession)
- [Get SMS session details](/docs/api/rest/reference/phone/methods/#operation/smsSessionDetails)

### phone_sms:read:admin

View all users' Zoom Phone SMS information

**Associated APIs:**

- [Get user's SMS sessions](/docs/api/rest/reference/phone/methods/#operation/userSmsSession)
- [Get account's SMS sessions](/docs/api/rest/reference/phone/methods/#operation/accountSmsSession)
- [Get SMS session details](/docs/api/rest/reference/phone/methods/#operation/smsSessionDetails)
- [Get SMS by message ID](/docs/api/rest/reference/phone/methods/#operation/smsByMessageId)
- [List user's SMS sessions in descending order](/docs/api/rest/reference/phone/methods/#operation/GetSmsSessions)
- [Sync SMS by session ID](/docs/api/rest/reference/phone/methods/#operation/smsSessionSync)

### phone_sms:write

View and manage your Zoom Phone SMS information

**Associated APIs:**

- [Post SMS message](/docs/api/rest/reference/phone/methods/#operation/postSmsMessage)

### phone_sms:write:admin

View and manage all users' Zoom Phone SMS information

**Associated APIs:**

- [Post SMS message](/docs/api/rest/reference/phone/methods/#operation/postSmsMessage)
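
The SMS write scopes list only "Post SMS message", while the read operations appear under the read scopes. A minimal sketch of looking up which user-level `phone_sms` scopes list the operations an app uses. The `scopes_for` helper is hypothetical.

```python
# User-level phone_sms scopes and the operation IDs listed under each.
SMS_USER_SCOPES = {
    "phone_sms:read": {
        "smsByMessageId",
        "userSmsSession",
        "GetSmsSessions",
        "smsSessionSync",
        "accountSmsSession",
        "smsSessionDetails",
    },
    "phone_sms:write": {"postSmsMessage"},
}


def scopes_for(operations: set) -> list:
    """Hypothetical helper: sorted scopes that list at least one requested operation."""
    known = set().union(*SMS_USER_SCOPES.values())
    unknown = operations - known
    if unknown:
        raise ValueError(f"no scope lists: {sorted(unknown)}")
    return sorted(scope for scope, ops in SMS_USER_SCOPES.items() if ops & operations)
```

For an app that reads a session and replies to it, the helper returns both `phone_sms:read` and `phone_sms:write`.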

### phone_voicemail:master

View and manage sub accounts' call voicemails

**Associated APIs:**

- [Download a phone voicemail](/docs/api/rest/reference/phone/ma/#operation/phoneDownloadVoicemailFile)
- [Delete a voicemail](/docs/api/rest/reference/phone/ma/#operation/deleteVoicemail)
- [Get user voicemail details from a call log](/docs/api/rest/reference/phone/ma/#operation/getVoicemailDetailsByCallIdOrCallLogId)
- [Get voicemail details](/docs/api/rest/reference/phone/ma/#operation/getVoicemailDetails)
- [Get account voicemails](/docs/api/rest/reference/phone/ma/#operation/accountVoiceMails)
- [Get user's voicemails](/docs/api/rest/reference/phone/ma/#operation/phoneUserVoiceMails)

### phone_voicemail:read

View your call voicemail information

**Associated APIs:**

- [Get voicemail details](/docs/api/rest/reference/phone/methods/#operation/getVoicemailDetails)
- [Get user voicemail details from a call log](/docs/api/rest/reference/phone/methods/#operation/getVoicemailDetailsByCallIdOrCallLogId)
- [Get user's voicemails](/docs/api/rest/reference/phone/methods/#operation/phoneUserVoiceMails)
- [Download a phone voicemail](/docs/api/rest/reference/phone/methods/#operation/phoneDownloadVoicemailFile)

### phone_voicemail:read:admin

View all users' call voicemail information

**Associated APIs:**

- [Get account voicemails](/docs/api/rest/reference/phone/methods/#operation/accountVoiceMails)
- [Download a phone voicemail](/docs/api/rest/reference/phone/methods/#operation/phoneDownloadVoicemailFile)
- [Get voicemail details](/docs/api/rest/reference/phone/methods/#operation/getVoicemailDetails)
- [Get user's voicemails](/docs/api/rest/reference/phone/methods/#operation/phoneUserVoiceMails)
- [Get user voicemail details from a call log](/docs/api/rest/reference/phone/methods/#operation/getVoicemailDetailsByCallIdOrCallLogId)

### phone_voicemail:write

View and manage your call voicemail information

**Associated APIs:**

- [Delete a voicemail](/docs/api/rest/reference/phone/methods/#operation/deleteVoicemail)
- [Update Voicemail Read Status](/docs/api/rest/reference/phone/methods/#operation/updateVoicemailReadStatus)

### phone_voicemail:write:admin

View and manage all users' call voicemail information

**Associated APIs:**

- [Delete a voicemail](/docs/api/rest/reference/phone/methods/#operation/deleteVoicemail)
- [Update Voicemail Read Status](/docs/api/rest/reference/phone/methods/#operation/updateVoicemailReadStatus)
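
"Delete a voicemail" is listed under both voicemail write scopes and under neither read scope. A minimal sketch that refuses to build the delete request when the token holds neither write scope. The base URL, the endpoint path, and the helper name are assumptions to verify against the linked API reference.

```python
from urllib.parse import quote
from urllib.request import Request

API_BASE = "https://api.zoom.us/v2"  # Assumption: REST API base URL.
VOICEMAIL_WRITE_SCOPES = {"phone_voicemail:write", "phone_voicemail:write:admin"}


def delete_voicemail_request(token: str, granted: set, voicemail_id: str) -> Request:
    """Hypothetical helper: build (but do not send) a DELETE request for a voicemail."""
    if not VOICEMAIL_WRITE_SCOPES & granted:
        raise PermissionError("a phone_voicemail write scope is required")
    # Assumption: endpoint path for the deleteVoicemail operation.
    url = f"{API_BASE}/phone/voice_mails/{quote(voicemail_id, safe='')}"
    return Request(url, method="DELETE", headers={"Authorization": f"Bearer {token}"})
```

The local check only fails fast; the server still enforces scopes on every call.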

## Quality Management

### qm_evaluations:read

Read evaluations

### qm_evaluations:read:admin

Read evaluations

### qm_interactions:read

View interactions

### qm_interactions:read:admin

View interactions

## Recording

### recording:master

View and manage sub accounts' user recordings

**Associated APIs:**

- [List all recordings](/docs/api/rest/reference/zoom-api/ma/#operation/recordingsList)
- [List archived files](/docs/api/rest/reference/zoom-api/ma/#operation/listArchivedFiles)
- [List an account's recordings](/docs/api/rest/reference/zoom-api/ma/#operation/ListRecordingsOfAnAccount)
- [Delete a recording file for a meeting or webinar](/docs/api/rest/reference/zoom-api/ma/#operation/recordingDeleteOne)
- [Recover meeting recordings](/docs/api/rest/reference/zoom-api/ma/#operation/recordingStatusUpdate)
- [Update registration questions](/docs/api/rest/reference/zoom-api/ma/#operation/recordingRegistrantQuestionUpdate)
- [Create a recording registrant](/docs/api/rest/reference/zoom-api/ma/#operation/meetingRecordingRegistrantCreate)
- [Recover a single recording](/docs/api/rest/reference/zoom-api/ma/#operation/recordingStatusUpdateOne)
- [Get meeting recording settings](/docs/api/rest/reference/zoom-api/ma/#operation/recordingSettingUpdate)
- [Delete meeting or webinar recordings](/docs/api/rest/reference/zoom-api/ma/#operation/recordingDelete)
- [Update a registrant's status](/docs/api/rest/reference/zoom-api/ma/#operation/meetingRecordingRegistrantStatus)
- [Update meeting recording settings](/docs/api/rest/reference/zoom-api/ma/#operation/recordingSettingsUpdate)
- [Get meeting recordings](/docs/api/rest/reference/zoom-api/ma/#operation/recordingGet)
- [List recording registrants](/docs/api/rest/reference/zoom-api/ma/#operation/meetingRecordingRegistrants)
- [Get registration questions](/docs/api/rest/reference/zoom-api/ma/#operation/recordingRegistrantsQuestionsGet)
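
The `recording:master` links point to the `/ma/` reference pages rather than the `/methods/` pages. A minimal sketch of targeting a sub account, assuming these master account variants take the regular endpoint path prefixed with `/accounts/{accountId}`. The prefix, the base URL, the example path, and the helper name are all assumptions.

```python
from urllib.parse import quote

API_BASE = "https://api.zoom.us/v2"  # Assumption: REST API base URL.


def sub_account_url(account_id: str, path: str) -> str:
    """Hypothetical helper: build the URL that targets `path` in a sub account."""
    if not path.startswith("/"):
        raise ValueError("path must start with '/'")
    # Assumption: master account calls prefix the path with /accounts/{accountId}.
    return f"{API_BASE}/accounts/{quote(account_id, safe='')}{path}"
```

For example, `sub_account_url("ACCOUNT_ID", "/users/USER_ID/recordings")` uses placeholder IDs to address one sub account user's recordings.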

### recording:read

View your recordings

**Associated APIs:**

- [Get a meeting transcript](/docs/api/rest/reference/zoom-api/methods/#operation/GetMeetingTranscript)
- [Get meeting recordings](/docs/api/rest/reference/zoom-api/methods/#operation/recordingGet)
- [Get registration questions](/docs/api/rest/reference/zoom-api/methods/#operation/recordingRegistrantsQuestionsGet)
- [List recording registrants](/docs/api/rest/reference/zoom-api/methods/#operation/meetingRecordingRegistrants)
- [List all recordings](/docs/api/rest/reference/zoom-api/methods/#operation/recordingsList)
- [Get a meeting's archived files](/docs/api/rest/reference/zoom-api/methods/#operation/getArchivedFiles)
- [Get meeting recording settings](/docs/api/rest/reference/zoom-api/methods/#operation/recordingSettingUpdate)

### recording:read:admin

View all user recordings

**Associated APIs:**

- [Get a meeting transcript](/docs/api/rest/reference/zoom-api/methods/#operation/GetMeetingTranscript)
- [List recording registrants](/docs/api/rest/reference/zoom-api/methods/#operation/meetingRecordingRegistrants)
- [Get meeting recording settings](/docs/api/rest/reference/zoom-api/methods/#operation/recordingSettingUpdate)
- [List all recordings](/docs/api/rest/reference/zoom-api/methods/#operation/recordingsList)
- [List archived files](/docs/api/rest/reference/zoom-api/methods/#operation/listArchivedFiles)
- [Get registration questions](/docs/api/rest/reference/zoom-api/methods/#operation/recordingRegistrantsQuestionsGet)
- [Get archived file statistics](/docs/api/rest/reference/zoom-api/methods/#operation/getArchivedFileStatistics)

### recording:write

View and manage your recordings

**Associated APIs:**

- [Create a recording registrant](/docs/api/rest/reference/zoom-api/methods/#operation/meetingRecordingRegistrantCreate)
- [Update a registrant's status](/docs/api/rest/reference/zoom-api/methods/#operation/meetingRecordingRegistrantStatus)
- [Delete a recording file for a meeting or webinar](/docs/api/rest/reference/zoom-api/methods/#operation/recordingDeleteOne)
- [Update an archived file's auto-delete status](/docs/api/rest/reference/zoom-api/methods/#operation/updateArchivedFile)
- [Recover meeting recordings](/docs/api/rest/reference/zoom-api/methods/#operation/recordingStatusUpdate)
- [Update meeting recording settings](/docs/api/rest/reference/zoom-api/methods/#operation/recordingSettingsUpdate)
- [Delete a meeting or webinar transcript](/docs/api/rest/reference/zoom-api/methods/#operation/DeleteMeetingTranscript)
- [Recover a single recording](/docs/api/rest/reference/zoom-api/methods/#operation/recordingStatusUpdateOne)
- [Get a meeting transcript](/docs/api/rest/reference/zoom-api/methods/#operation/GetMeetingTranscript)
- [Delete meeting or webinar recordings](/docs/api/rest/reference/zoom-api/methods/#operation/recordingDelete)
- [Update registration questions](/docs/api/rest/reference/zoom-api/methods/#operation/recordingRegistrantQuestionUpdate)
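
A sketch of how "Delete meeting or webinar recordings" and "Recover meeting recordings" might pair up under `recording:write`. The paths, the `trash` and `recover` action values, and the double-encoding rule for meeting UUIDs are assumptions to check against the linked reference. The helper names are hypothetical, and the functions only build the requests without sending them.

```python
import json
from urllib.parse import quote
from urllib.request import Request

API_BASE = "https://api.zoom.us/v2"  # assumed base URL


def encode_uuid(uuid):
    """Percent-encode a meeting UUID for use as a path segment."""
    encoded = quote(uuid, safe="")
    # Assumption: UUIDs that start with "/" or contain "//" are encoded twice.
    if uuid.startswith("/") or "//" in uuid:
        encoded = quote(encoded, safe="")
    return encoded


def trash_recordings(token, uuid):
    """Hypothetical helper: build a request that moves recordings to the trash."""
    return Request(
        f"{API_BASE}/meetings/{encode_uuid(uuid)}/recordings?action=trash",  # assumed
        headers={"Authorization": f"Bearer {token}"},
        method="DELETE",
    )


def recover_recordings(token, uuid):
    """Hypothetical helper: build a request that restores trashed recordings."""
    return Request(
        f"{API_BASE}/meetings/{encode_uuid(uuid)}/recordings/status",  # assumed
        data=json.dumps({"action": "recover"}).encode("utf-8"),
        headers={
            "Authorization": f"Bearer {token}",
            "Content-Type": "application/json",
        },
        method="PUT",
    )
```

Either request can be sent with `urllib.request.urlopen`.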

### recording:write:admin

View and manage all user recordings

**Associated APIs:**

- [Recover a single recording](/docs/api/rest/reference/zoom-api/methods/#operation/recordingStatusUpdateOne)
- [Delete meeting or webinar recordings](/docs/api/rest/reference/zoom-api/methods/#operation/recordingDelete)
- [Update an archived file's auto-delete status](/docs/api/rest/reference/zoom-api/methods/#operation/updateArchivedFile)
- [Update registration questions](/docs/api/rest/reference/zoom-api/methods/#operation/recordingRegistrantQuestionUpdate)
- [Create a recording registrant](/docs/api/rest/reference/zoom-api/methods/#operation/meetingRecordingRegistrantCreate)
- [Update meeting recording settings](/docs/api/rest/reference/zoom-api/methods/#operation/recordingSettingsUpdate)
- [Delete a meeting's archived files](/docs/api/rest/reference/zoom-api/methods/#operation/deleteArchivedFiles)
- [Update a registrant's status](/docs/api/rest/reference/zoom-api/methods/#operation/meetingRecordingRegistrantStatus)
- [Delete a recording file for a meeting or webinar](/docs/api/rest/reference/zoom-api/methods/#operation/recordingDeleteOne)
- [Recover meeting recordings](/docs/api/rest/reference/zoom-api/methods/#operation/recordingStatusUpdate)
- [Get a meeting transcript](/docs/api/rest/reference/zoom-api/methods/#operation/GetMeetingTranscript)
- [Delete a meeting or webinar transcript](/docs/api/rest/reference/zoom-api/methods/#operation/DeleteMeetingTranscript)
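
Several operations appear under more than one recording scope. The sketch below copies a few entries from the `recording:read`, `recording:read:admin`, `recording:write`, and `recording:write:admin` lists and checks them against a granted scope string. It assumes the token response reports scopes as a space-delimited string. The `can_call` helper is hypothetical.

```python
# Operation IDs mapped to the recording scopes that list them (partial table).
OPERATION_SCOPES = {
    "recordingsList": {"recording:read", "recording:read:admin"},
    "listArchivedFiles": {"recording:read:admin"},
    "recordingDelete": {"recording:write", "recording:write:admin"},
    "deleteArchivedFiles": {"recording:write:admin"},
    "GetMeetingTranscript": {
        "recording:read",
        "recording:read:admin",
        "recording:write",
        "recording:write:admin",
    },
}


def can_call(operation, granted_scope):
    """Hypothetical helper: True if any granted scope lists the operation."""
    granted = set(granted_scope.split())  # assumed space-delimited scope string
    # Operations missing from the table are treated as not allowed.
    return bool(OPERATION_SCOPES.get(operation, set()) & granted)
```

For example, `can_call("recordingsList", "recording:write")` is false, because among these four scopes that operation is listed only under the read scopes.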

## Report

### report:master

View sub accounts' report data

**Associated APIs:**

- [Get webinar participant reports](/docs/api/rest/reference/zoom-api/ma/#operation/reportWebinarParticipants)
- [Get meeting reports](/docs/api/rest/reference/zoom-api/ma/#operation/reportMeetings)
- [Get webinar Q&A report](/docs/api/rest/reference/zoom-api/ma/#operation/reportWebinarQA)
- [Get telephone reports](/docs/api/rest/reference/zoom-api/ma/#operation/reportTelephone)
- [Get operation logs report](/docs/api/rest/reference/zoom-api/ma/#operation/reportOperationLogs)
- [Get remote support report](/docs/api/rest/reference/zoom-api/ma/#operation/Getremotesupportreport)
- [Get sign-in / sign-out activity report](/docs/api/rest/reference/zoom-api/ma/#operation/reportSignInSignOutActivities)
- [Get webinar poll reports](/docs/api/rest/reference/zoom-api/ma/#operation/reportWebinarPolls)
- [Get upcoming events reports](/docs/api/rest/reference/zoom-api/ma/#operation/reportUpcomingEvents)
- [Get a meeting activities report](/docs/api/rest/reference/zoom-api/ma/#operation/reportMeetingactivitylogs)
- [Get cloud recording usage report](/docs/api/rest/reference/zoom-api/ma/#operation/reportCloudRecording)
- [Get meeting Q&A report](/docs/api/rest/reference/zoom-api/ma/#operation/reportMeetingQA)
- [Get daily usage report](/docs/api/rest/reference/zoom-api/ma/#operation/reportDaily)
- [Get webinar detail reports](/docs/api/rest/reference/zoom-api/ma/#operation/reportWebinarDetails)
- [Get billing invoice reports](/docs/api/rest/reference/zoom-api/ma/#operation/getBillingInvoicesReports)
- [Get meeting poll reports](/docs/api/rest/reference/zoom-api/ma/#operation/reportMeetingPolls)
- [Get meeting participant reports](/docs/api/rest/reference/zoom-api/ma/#operation/reportMeetingParticipants)
- [Get history meeting and webinar list](/docs/api/rest/reference/zoom-api/ma/#operation/Gethistorymeetingandwebinarlist)
- [Get billing reports](/docs/api/rest/reference/zoom-api/ma/#operation/getBillingReport)
- [Get meeting survey report](/docs/api/rest/reference/zoom-api/ma/#operation/reportMeetingSurvey)
- [Get meeting detail reports](/docs/api/rest/reference/zoom-api/ma/#operation/reportMeetingDetails)
- [Get active or inactive host reports](/docs/api/rest/reference/zoom-api/ma/#operation/reportUsers)
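
The `report:master` links point at the `ma` (master account) reference rather than the `methods` reference. A minimal sketch of the difference, assuming a master call targets a sub account by prefixing the regular path with `/accounts/{accountId}`. The base URL, the prefix rule, the `/report/daily` path, and the helper name are assumptions.

```python
from urllib.parse import quote

API_BASE = "https://api.zoom.us/v2"  # assumed base URL


def endpoint(path, sub_account_id=None):
    """Hypothetical helper: build a regular URL or a master-account URL."""
    if sub_account_id is None:
        return f"{API_BASE}{path}"
    # Assumption: master APIs nest the regular path under the sub account ID.
    return f"{API_BASE}/accounts/{quote(sub_account_id, safe='')}{path}"


own_report_url = endpoint("/report/daily")  # assumed path
sub_report_url = endpoint("/report/daily", "SUB_ACCOUNT_ID")  # placeholder ID
```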

### report:read:admin

View report data

**Associated APIs:**

- [Get upcoming events reports](/docs/api/rest/reference/zoom-api/methods/#operation/reportUpcomingEvents)
- [Get meeting detail reports](/docs/api/rest/reference/zoom-api/methods/#operation/reportMeetingDetails)
- [Get sign-in / sign-out activity report](/docs/api/rest/reference/zoom-api/methods/#operation/reportSignInSignOutActivities)
- [Get remote support report](/docs/api/rest/reference/zoom-api/methods/#operation/Getremotesupportreport)
- [Get billing reports](/docs/api/rest/reference/zoom-api/methods/#operation/getBillingReport)
- [Get meeting survey report](/docs/api/rest/reference/zoom-api/methods/#operation/reportMeetingSurvey)
- [Get daily usage report](/docs/api/rest/reference/zoom-api/methods/#operation/reportDaily)
- [Get billing invoice reports](/docs/api/rest/reference/zoom-api/methods/#operation/getBillingInvoicesReports)
- [Get webinar Q&A report](/docs/api/rest/reference/zoom-api/methods/#operation/reportWebinarQA)
- [Get active or inactive host reports](/docs/api/rest/reference/zoom-api/methods/#operation/reportUsers)
- [Get meeting participant reports](/docs/api/rest/reference/zoom-api/methods/#operation/reportMeetingParticipants)
- [Get meeting poll reports](/docs/api/rest/reference/zoom-api/methods/#operation/reportMeetingPolls)
- [Get webinar survey report](/docs/api/rest/reference/zoom-api/methods/#operation/reportWebinarSurvey)
- [Get webinar detail reports](/docs/api/rest/reference/zoom-api/methods/#operation/reportWebinarDetails)
- [Get telephone reports](/docs/api/rest/reference/zoom-api/methods/#operation/reportTelephone)
- [Get history meeting and webinar list](/docs/api/rest/reference/zoom-api/methods/#operation/Gethistorymeetingandwebinarlist)
- [Get meeting Q&A report](/docs/api/rest/reference/zoom-api/methods/#operation/reportMeetingQA)
- [Get webinar participant reports](/docs/api/rest/reference/zoom-api/methods/#operation/reportWebinarParticipants)
- [Get cloud recording usage report](/docs/api/rest/reference/zoom-api/methods/#operation/reportCloudRecording)
- [Get meeting reports](/docs/api/rest/reference/zoom-api/methods/#operation/reportMeetings)
- [Get webinar poll reports](/docs/api/rest/reference/zoom-api/methods/#operation/reportWebinarPolls)
- [Get a meeting activities report](/docs/api/rest/reference/zoom-api/methods/#operation/reportMeetingactivitylogs)
- [Get operation logs report](/docs/api/rest/reference/zoom-api/methods/#operation/reportOperationLogs)
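
A sketch of using "Get daily usage report" with a `report:read:admin` token to total one month of activity. The path, the `year` and `month` parameters, and the `dates`, `meetings`, and `meeting_minutes` response fields are assumptions to verify. The helper names are hypothetical.

```python
from urllib.parse import urlencode
from urllib.request import Request

API_BASE = "https://api.zoom.us/v2"  # assumed base URL


def daily_report_request(token, year, month):
    """Hypothetical helper: build the request for one month of daily usage."""
    query = urlencode({"year": year, "month": month})  # assumed parameters
    return Request(
        f"{API_BASE}/report/daily?{query}",  # assumed path
        headers={"Authorization": f"Bearer {token}"},
    )


def monthly_totals(report):
    """Sum per-day counts from a decoded response (field names are assumed)."""
    days = report.get("dates", [])
    return {
        "meetings": sum(day.get("meetings", 0) for day in days),
        "meeting_minutes": sum(day.get("meeting_minutes", 0) for day in days),
    }
```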

### report_chat:read:admin

View your team chat history report

**Associated APIs:**

- [Get chat message reports](/docs/api/rest/reference/chat/methods/#operation/reportChatMessages)
- [Get chat sessions reports](/docs/api/rest/reference/chat/methods/#operation/reportChatSessions)

### zva_report:read:admin

View Zoom Virtual Agent (ZVA) engagements

**Associated APIs:**

- [Get ZVA transcripts](/docs/api/rest/reference/virtual-agent/methods/#operation/GetZVATranscripts)
- [Get ZVA variable details](/docs/api/rest/reference/virtual-agent/methods/#operation/GetZVAengagementvariabledetails)
- [Get ZVA query details](/docs/api/rest/reference/virtual-agent/methods/#operation/GetZVAQueryDetails)
- [Get ZVA surveys](/docs/api/rest/reference/virtual-agent/methods/#operation/GetZVASurveys)
- [Get ZVA engagements](/docs/api/rest/reference/virtual-agent/methods/#operation/GetZVAEngagements)

## Role

### role:master

View and manage sub account user roles

**Associated APIs:**

- [Assign a role](/docs/api/rest/reference/account/ma/#operation/AddRoleMembers)
- [Get role information](/docs/api/rest/reference/account/ma/#operation/getRoleInformation)
- [Create a role](/docs/api/rest/reference/account/ma/#operation/createRole)
- [Update role information](/docs/api/rest/reference/account/ma/#operation/updateRole)
- [List members in a role](/docs/api/rest/reference/account/ma/#operation/roleMembers)
- [List roles](/docs/api/rest/reference/account/ma/#operation/roles)
- [Unassign a role](/docs/api/rest/reference/account/ma/#operation/roleMemberDelete)
- [Delete a role](/docs/api/rest/reference/account/ma/#operation/deleteRole)

### role:read:admin

View all user roles

**Associated APIs:**

- [List members in a role](/docs/api/rest/reference/account/methods/#operation/roleMembers)
- [List roles](/docs/api/rest/reference/account/methods/#operation/roles)
- [Get role information](/docs/api/rest/reference/account/methods/#operation/getRoleInformation)

### role:write:admin

View and manage all user roles

**Associated APIs:**

- [List roles](/docs/api/rest/reference/account/methods/#operation/roles)
- [Update role information](/docs/api/rest/reference/account/methods/#operation/updateRole)
- [Delete a role](/docs/api/rest/reference/account/methods/#operation/deleteRole)
- [Unassign a role](/docs/api/rest/reference/account/methods/#operation/roleMemberDelete)
- [Assign a role](/docs/api/rest/reference/account/methods/#operation/AddRoleMembers)
- [Get role information](/docs/api/rest/reference/account/methods/#operation/getRoleInformation)
- [Create a role](/docs/api/rest/reference/account/methods/#operation/createRole)
- [List members in a role](/docs/api/rest/reference/account/methods/#operation/roleMembers)
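
A minimal sketch of "Assign a role" with a `role:write:admin` token, splitting a list of users across several requests. The path, the `members` body shape, and the batch size of 30 are assumptions to confirm against the linked reference. The helper name is hypothetical.

```python
import json
from urllib.parse import quote
from urllib.request import Request

API_BASE = "https://api.zoom.us/v2"  # assumed base URL
BATCH_SIZE = 30  # assumed per-request member limit


def assign_role_requests(token, role_id, emails):
    """Hypothetical helper: yield one POST request per batch of users."""
    url = f"{API_BASE}/roles/{quote(role_id, safe='')}/members"  # assumed path
    for start in range(0, len(emails), BATCH_SIZE):
        batch = emails[start:start + BATCH_SIZE]
        body = {"members": [{"email": email} for email in batch]}  # assumed shape
        yield Request(
            url,
            data=json.dumps(body).encode("utf-8"),
            headers={
                "Authorization": f"Bearer {token}",
                "Content-Type": "application/json",
            },
            method="POST",
        )
```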

## Room

### room:master

View and manage sub accounts' Zoom Rooms information

**Associated APIs:**

- [Get Digital Signage content folder](/docs/api/rest/reference/zoom-rooms/ma/#operation/Getdigitalsignagecontentfolderdetails)
- [Get device information](/docs/api/rest/reference/zoom-rooms/ma/#operation/getRoomDevices)
- [Change a Zoom Room's location](/docs/api/rest/reference/zoom-rooms/ma/#operation/changeZRLocation)
- [List Digital Signage library playlists](/docs/api/rest/reference/zoom-rooms/ma/#operation/ListDigitalSignagelibraryplaylists)
- [Create a device profile](/docs/api/rest/reference/zoom-rooms/ma/#operation/createRoomDeviceProfile)
- [Get Digital Signage library playlist content items](/docs/api/rest/reference/zoom-rooms/ma/#operation/GetDigitalSignagelibraryplaylistcontentitems)
- [Get Digital Signage library playlist](/docs/api/rest/reference/zoom-rooms/ma/#operation/GetDigitalSignagelibraryplaylist)
- [Get Zoom Room location profile](/docs/api/rest/reference/zoom-rooms/ma/#operation/getZRLocationProfile)
- [Update Zoom Room location profile](/docs/api/rest/reference/zoom-rooms/ma/#operation/updateZRLocationProfile)
- [Get Zoom Room account profile](/docs/api/rest/reference/zoom-rooms/ma/#operation/getZRAccountProfile)
- [Delete a location](/docs/api/rest/reference/zoom-rooms/ma/#operation/deleteAZRLocation)
- [Get Digital Signage content item](/docs/api/rest/reference/zoom-rooms/ma/#operation/Getdigitalsignagecontentitem)
- [Get Zoom Room settings](/docs/api/rest/reference/zoom-rooms/ma/#operation/getZRSettings)
- [Delete a device profile](/docs/api/rest/reference/zoom-rooms/ma/#operation/deleteRoomProfile)
- [List Digital Signage contents](/docs/api/rest/reference/zoom-rooms/ma/#operation/listDigitalSignageContent)
- [Get Zoom Rooms virtual controller URL](/docs/api/rest/reference/zoom-rooms/ma/#operation/getWebzrcUrl)
- [Add a Digital Signage URL](/docs/api/rest/reference/zoom-rooms/ma/#operation/AddadigitalsignageURL)
- [Get location settings](/docs/api/rest/reference/zoom-rooms/ma/#operation/getZRLocationSettings)
- [List Zoom Rooms](/docs/api/rest/reference/zoom-rooms/ma/#operation/listZoomRooms)
- [List Digital Signage content items](/docs/api/rest/reference/zoom-rooms/ma/#operation/GETListdigitalsignagecontentitems)
- [Update Zoom Room account profile](/docs/api/rest/reference/zoom-rooms/ma/#operation/updateZRAccProfile)
- [Use Zoom Room controls](/docs/api/rest/reference/zoom-rooms/ma/#operation/ZoomRoomsControls)
- [List device profiles](/docs/api/rest/reference/zoom-rooms/ma/#operation/getRoomProfiles)
- [Update Zoom Room account settings](/docs/api/rest/reference/zoom-rooms/ma/#operation/updateZoomRoomAccSettings)
- [Update Digital Signage library playlist content items](/docs/api/rest/reference/zoom-rooms/ma/#operation/UpdateDigitalSignagelibraryplaylistcontentitems)
- [Get Zoom Room location structure](/docs/api/rest/reference/zoom-rooms/ma/#operation/getZRLocationStructure)
- [Update location settings](/docs/api/rest/reference/zoom-rooms/ma/#operation/updateZRLocationSettings)
- [Change Zoom Rooms app version](/docs/api/rest/reference/zoom-rooms/ma/#operation/changeZoomRoomsAppVersion)
- [Delete a Digital Signage content folder](/docs/api/rest/reference/zoom-rooms/ma/#operation/Deleteadigitalsignagecontentfolder)
- [Change the assigned parent location](/docs/api/rest/reference/zoom-rooms/ma/#operation/changeParentLocation)
- [Add a location](/docs/api/rest/reference/zoom-rooms/ma/#operation/addAZRLocation)
- [Update a Digital Signage content folder](/docs/api/rest/reference/zoom-rooms/ma/#operation/Updateadigitalsignagecontentfolder)
- [Update E911 Digital Signage](/docs/api/rest/reference/zoom-rooms/ma/#operation/manageE911signage)
- [Add a Digital Signage content folder](/docs/api/rest/reference/zoom-rooms/ma/#operation/Addadigitalsignagecontentfolder)
- [Add a Zoom Room](/docs/api/rest/reference/zoom-rooms/ma/#operation/addARoom)
- [Add a Digital Signage library playlist](/docs/api/rest/reference/zoom-rooms/ma/#operation/AddaDigitalSignagelibraryplaylist)
- [Config Zoom Room Controller Apps](/docs/api/rest/reference/zoom-rooms/methods/#operation/ConfigZoomRoomControllerApps)
- [Delete Digital Signage library playlist](/docs/api/rest/reference/zoom-rooms/ma/#operation/DeleteDigitalSignagelibraryplaylist)
- [Delete a Digital Signage content item](/docs/api/rest/reference/zoom-rooms/ma/#operation/Deleteadigitalsignagecontentitem)
- [Delete a Zoom Room](/docs/api/rest/reference/zoom-rooms/ma/#operation/deleteAZoomRoom)
- [Update Zoom Room settings](/docs/api/rest/reference/zoom-rooms/ma/#operation/updateZRSettings)
- [Update Zoom Rooms location structure](/docs/api/rest/reference/zoom-rooms/ma/#operation/updateZoomRoomsLocationStructure)
- [List Zoom Room locations](/docs/api/rest/reference/zoom-rooms/ma/#operation/listZRLocations)
- [Get Zoom Room account settings](/docs/api/rest/reference/zoom-rooms/ma/#operation/getZRAccountSettings)
- [Update a device profile](/docs/api/rest/reference/zoom-rooms/ma/#operation/updateDeviceProfile)
- [Update a Digital Signage content item's attributes](/docs/api/rest/reference/zoom-rooms/ma/#operation/Updateadigitalsignagecontentitemattributes)
- [Get a device profile](/docs/api/rest/reference/zoom-rooms/ma/#operation/getRoomProfile)
- [Update a Digital Signage library playlist](/docs/api/rest/reference/zoom-rooms/ma/#operation/UpdateaDigitalSignagelibraryplaylist)
- [List Zoom Room devices](/docs/api/rest/reference/zoom-rooms/ma/#operation/listZRDevices)

### room:read:admin

View all users' Zoom Rooms information

**Associated APIs:**

- [Get Digital Signage content folder](/docs/api/rest/reference/zoom-rooms/methods/#operation/Getdigitalsignagecontentfolderdetails)
- [Get device information](/docs/api/rest/reference/zoom-rooms/methods/#operation/getRoomDevices)
- [List released workspaces by timeout](/docs/api/rest/reference/zoom-rooms/methods/#operation/getWorksapceReservationReleaseInof)
- [Get Zoom Rooms virtual controller URL](/docs/api/rest/reference/zoom-rooms/methods/#operation/getWebzrcUrl)
- [List Digital Signage contents](/docs/api/rest/reference/zoom-rooms/methods/#operation/listDigitalSignageContent)
- [Get Digital Signage library playlist](/docs/api/rest/reference/zoom-rooms/methods/#operation/GetDigitalSignagelibraryplaylist)
- [List Digital Signage library playlists](/docs/api/rest/reference/zoom-rooms/methods/#operation/ListDigitalSignagelibraryplaylists)
- [Get Zoom Room account profile](/docs/api/rest/reference/zoom-rooms/methods/#operation/getZRAccountProfile)
- [Get Digital Signage content item](/docs/api/rest/reference/zoom-rooms/methods/#operation/Getdigitalsignagecontentitem)
- [List Zoom Rooms background image library contents](/docs/api/rest/reference/zoom-rooms/methods/#operation/ListZoomRoomsbackgroundimagelibrarycontents)
- [Get Zoom Room settings](/docs/api/rest/reference/zoom-rooms/methods/#operation/getZRSettings)
- [Get Digital Signage library playlist content items](/docs/api/rest/reference/zoom-rooms/methods/#operation/GetDigitalSignagelibraryplaylistcontentitems)
- [List Zoom Room devices](/docs/api/rest/reference/zoom-rooms/methods/#operation/listZRDevices)
- [Get Zoom Room account settings](/docs/api/rest/reference/zoom-rooms/methods/#operation/getZRAccountSettings)
- [Get Zoom Room sensor data](/docs/api/rest/reference/zoom-rooms/methods/#operation/getZRSensorData)
- [Get Zoom Rooms background image library content](/docs/api/rest/reference/zoom-rooms/methods/#operation/GetZoomRoomsBackgroundImageLibraryContent)
- [Get a device profile](/docs/api/rest/reference/zoom-rooms/methods/#operation/getRoomProfile)
- [Get a calendar resource by ID](/docs/api/rest/reference/zoom-rooms/methods/#operation/getCalendarResourceById)
- [List Digital Signage library playlist published rooms](/docs/api/rest/reference/zoom-rooms/methods/#operation/ListDigitalSignagelibraryplaylistpublishedrooms)
- [List all Zoom Room tags](/docs/api/rest/reference/zoom-rooms/methods/#operation/listZoomRoomTags)
- [List device profiles](/docs/api/rest/reference/zoom-rooms/methods/#operation/getRoomProfiles)
- [List default Zoom Rooms background image library contents](/docs/api/rest/reference/zoom-rooms/methods/#operation/ListDefaultZoomRoomsBackgroundImageLibrarycontents)
- [Get Zoom Room profile](/docs/api/rest/reference/zoom-rooms/methods/#operation/getZRProfile)
- [List Zoom Room locations](/docs/api/rest/reference/zoom-rooms/methods/#operation/listZRLocations)
- [List calendar services](/docs/api/rest/reference/zoom-rooms/methods/#operation/getCalendarServices)
- [Get Zoom Rooms background image library folder](/docs/api/rest/reference/zoom-rooms/methods/#operation/GetZoomRoomsBackgroundLibraryFolder)
- [List Zoom Rooms background image library folders](/docs/api/rest/reference/zoom-rooms/methods/#operation/ListZoomRoomsBackgroundLibraryFolders)
- [List Zoom Rooms](/docs/api/rest/reference/zoom-rooms/methods/#operation/listZoomRooms)
- [List Digital Signage content items](/docs/api/rest/reference/zoom-rooms/methods/#operation/GETListdigitalsignagecontentitems)
- [List calendar resources by calendar service](/docs/api/rest/reference/zoom-rooms/methods/#operation/getCalendarResourcesByServiceId)
- [Get Zoom Room location structure](/docs/api/rest/reference/zoom-rooms/methods/#operation/getZRLocationStructure)
- [Get Zoom Room location profile](/docs/api/rest/reference/zoom-rooms/methods/#operation/getZRLocationProfile)
- [Get location settings](/docs/api/rest/reference/zoom-rooms/methods/#operation/getZRLocationSettings)
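
A sketch of using "List Zoom Rooms" with a `room:read:admin` token to group rooms by status. The `/rooms` path, the `page_size` parameter, and the `rooms`, `name`, and `status` response fields are assumptions to verify. The helper names are hypothetical, and only a single page of results is handled.

```python
from collections import defaultdict
from urllib.request import Request

API_BASE = "https://api.zoom.us/v2"  # assumed base URL


def list_rooms_request(token, page_size=100):
    """Hypothetical helper: build the request for one page of Zoom Rooms."""
    return Request(
        f"{API_BASE}/rooms?page_size={page_size}",  # assumed path and parameter
        headers={"Authorization": f"Bearer {token}"},
    )


def rooms_by_status(page):
    """Group room names by status from a decoded page (field names are assumed)."""
    grouped = defaultdict(list)
    for room in page.get("rooms", []):
        # Rooms without a status field are collected under "unknown".
        grouped[room.get("status", "unknown")].append(room["name"])
    return dict(grouped)
```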

### room:write:admin

View and manage all users' Zoom Rooms information

**Associated APIs:**

- [Delete a Digital Signage content item](/docs/api/rest/reference/zoom-rooms/methods/#operation/Deleteadigitalsignagecontentitem)
- [Delete a Zoom Room](/docs/api/rest/reference/zoom-rooms/methods/#operation/deleteAZoomRoom)
- [Update Zoom Room account profile](/docs/api/rest/reference/zoom-rooms/methods/#operation/updateZRAccProfile)
- [Delete a calendar service](/docs/api/rest/reference/zoom-rooms/methods/#operation/deleteACalendarService)
- [Update location settings](/docs/api/rest/reference/zoom-rooms/methods/#operation/updateZRLocationSettings)
- [Change Zoom Rooms app version](/docs/api/rest/reference/zoom-rooms/methods/#operation/changeZoomRoomsAppVersion)
- [Update a Zoom Room profile](/docs/api/rest/reference/zoom-rooms/methods/#operation/updateRoomProfile)
- [Add a calendar resource to a calendar service](/docs/api/rest/reference/zoom-rooms/methods/#operation/addACalendarResourceToCalendarService)
- [Update Digital Signage library playlist published rooms](/docs/api/rest/reference/zoom-rooms/methods/#operation/UpdateDigitalSignagelibraryplaylistpublishedrooms)
- [Add a Digital Signage content folder](/docs/api/rest/reference/zoom-rooms/methods/#operation/Addadigitalsignagecontentfolder)
- [Add a Digital Signage library playlist](/docs/api/rest/reference/zoom-rooms/methods/#operation/AddaDigitalSignagelibraryplaylist)
- [Delete Zoom Rooms Background Image Library Content](/docs/api/rest/reference/zoom-rooms/methods/#operation/DeleteZoomRoomsBackgroundImageLibraryContent)
- [Un-assign Tags from a Zoom Room](/docs/api/rest/reference/zoom-rooms/methods/#operation/unassignZoomRoomTag)
- [Config Zoom Room Controller Apps](/docs/api/rest/reference/zoom-rooms/methods/#operation/ConfigZoomRoomControllerApps)
- [Delete Digital Signage library playlist](/docs/api/rest/reference/zoom-rooms/methods/#operation/DeleteDigitalSignagelibraryplaylist)
- [Add a Digital Signage URL](/docs/api/rest/reference/zoom-rooms/methods/#operation/AddadigitalsignageURL)
- [Update Zoom Room settings](/docs/api/rest/reference/zoom-rooms/methods/#operation/updateZRSettings)
- [Update Zoom Rooms location structure](/docs/api/rest/reference/zoom-rooms/methods/#operation/updateZoomRoomsLocationStructure)
- [Update Digital Signage library playlist content items](/docs/api/rest/reference/zoom-rooms/methods/#operation/UpdateDigitalSignagelibraryplaylistcontentitems)
- [Start calendar service sync process](/docs/api/rest/reference/zoom-rooms/methods/#operation/syncACalendarService)
- [Create a new Zoom Rooms tag](/docs/api/rest/reference/zoom-rooms/methods/#operation/createZoomRoomTag)
- [Create a device profile](/docs/api/rest/reference/zoom-rooms/methods/#operation/createRoomDeviceProfile)
- [Delete Zoom Rooms background image library folder](/docs/api/rest/reference/zoom-rooms/methods/#operation/DeleteZoomRoomsBackgroundLibraryFolder)
- [Delete a Digital Signage content folder](/docs/api/rest/reference/zoom-rooms/methods/#operation/Deleteadigitalsignagecontentfolder)
- [Change a Zoom Room's location](/docs/api/rest/reference/zoom-rooms/methods/#operation/changeZRLocation)
- [Update Zoom Room account settings](/docs/api/rest/reference/zoom-rooms/methods/#operation/updateZoomRoomAccSettings)
- [Delete a calendar resource](/docs/api/rest/reference/zoom-rooms/methods/#operation/deleteACalendarResource)
- [Update a Digital Signage image or video file](/docs/api/rest/reference/zoom-rooms/methods/#operation/Updateadigitalsignageimageorvideofile)
- [Add a Zoom Room](/docs/api/rest/reference/zoom-rooms/methods/#operation/addARoom)
- [Add a Digital Signage image or video](/docs/api/rest/reference/zoom-rooms/methods/#operation/Adddigitalsignageimageorvideo)
- [Use Zoom Room controls](/docs/api/rest/reference/zoom-rooms/methods/#operation/ZoomRoomsControls)
- [Update a Digital Signage content folder](/docs/api/rest/reference/zoom-rooms/methods/#operation/Updateadigitalsignagecontentfolder)
- [Update a Digital Signage content item's attributes](/docs/api/rest/reference/zoom-rooms/methods/#operation/Updateadigitalsignagecontentitemattributes)
- [Add a location](/docs/api/rest/reference/zoom-rooms/methods/#operation/addAZRLocation)
- [Update E911 Digital Signage](/docs/api/rest/reference/zoom-rooms/methods/#operation/manageE911signage)
- [Delete a Zoom Room user device](/docs/api/rest/reference/zoom-rooms/methods/#operation/deleteDevice)
- [Assign tags to Zoom Rooms by location ID](/docs/api/rest/reference/zoom-rooms/methods/#operation/AssignTagsToZoomRoomsByLocationID)
- [Delete a device profile](/docs/api/rest/reference/zoom-rooms/methods/#operation/deleteRoomProfile)
- [Delete a location](/docs/api/rest/reference/zoom-rooms/methods/#operation/deleteAZRLocation)
- [Delete tag](/docs/api/rest/reference/zoom-rooms/methods/#operation/deleteZoomRoomTag)
- [Update a device profile](/docs/api/rest/reference/zoom-rooms/methods/#operation/updateDeviceProfile)
- [Get a device profile](/docs/api/rest/reference/zoom-rooms/methods/#operation/getRoomProfile)
- [Update Zoom Rooms background image library content](/docs/api/rest/reference/zoom-rooms/methods/#operation/UpdateZoomRoomsBackgroundImageLibraryContent)
- [Update a Digital Signage library playlist](/docs/api/rest/reference/zoom-rooms/methods/#operation/UpdateaDigitalSignagelibraryplaylist)
- [Edit tag](/docs/api/rest/reference/zoom-rooms/methods/#operation/editZoomRoomTag)
- [Update Zoom Room location profile](/docs/api/rest/reference/zoom-rooms/methods/#operation/updateZRLocationProfile)
- [Add Zoom Rooms background image library folder](/docs/api/rest/reference/zoom-rooms/methods/#operation/AddZoomRoomsBackgroundLibraryFolder)
- [Change the assigned parent location](/docs/api/rest/reference/zoom-rooms/methods/#operation/changeParentLocation)
- [Assign tags to a Zoom Room](/docs/api/rest/reference/zoom-rooms/methods/#operation/AssignTagsToAZoomRoom)
- [Update Zoom Rooms background image library folder](/docs/api/rest/reference/zoom-rooms/methods/#operation/UpdateaZoomRoomsBackgroundLibraryFolderName)
- [Add Zoom Rooms background image library content](/docs/api/rest/reference/zoom-rooms/methods/#operation/AddZoomRoomsBackgroundImageLibraryContent)

## Rooms Web

### room:read:master

View sub accounts' Zoom Rooms information

**Associated APIs:**

- [List Digital Signage library playlist published rooms](/docs/api/rest/reference/zoom-rooms/ma/#operation/ListDigitalSignagelibraryplaylistpublishedrooms)

### room:write:master

Manage sub accounts' Zoom Rooms information

**Associated APIs:**

- [Update Digital Signage library playlist published rooms](/docs/api/rest/reference/zoom-rooms/ma/#operation/UpdateDigitalSignagelibraryplaylistpublishedrooms)
- [Add a Digital Signage image or video](/docs/api/rest/reference/zoom-rooms/ma/#operation/Adddigitalsignageimageorvideo)
- [Delete a Digital Signage content item](/docs/api/rest/reference/zoom-rooms/methods/#operation/Deleteadigitalsignagecontentitem)
- [Update a Digital Signage image or video file](/docs/api/rest/reference/zoom-rooms/ma/#operation/Updateadigitalsignageimageorvideofile)

## SCIM2

### scim2

Call the Zoom SCIM2 API

**Associated APIs:**

- [Get a user](/docs/api/rest/reference/scim-api/methods/#operation/userSCIM2Get)
- [List users](/docs/api/rest/reference/scim-api/methods/#operation/userSCIM2List)
- [List groups](/docs/api/rest/reference/scim-api/methods/#operation/groupSCIM2List)
- [Delete a group](/docs/api/rest/reference/scim-api/methods/#operation/groupSCIM2Delete)
- [Create a group](/docs/api/rest/reference/scim-api/methods/#operation/groupScim2Create)
- [Update a group](/docs/api/rest/reference/scim-api/methods/#operation/groupSCIM2Update)
- [Deactivate a user](/docs/api/rest/reference/scim-api/methods/#operation/userADSCIM2Deactivate)
- [Get a group](/docs/api/rest/reference/scim-api/methods/#operation/groupSCIM2Get)
- [Update a user](/docs/api/rest/reference/scim-api/methods/#operation/userSCIM2Update)
- [Create a user](/docs/api/rest/reference/scim-api/methods/#operation/userScim2Create)
- [Delete a user](/docs/api/rest/reference/scim-api/methods/#operation/userSCIM2Delete)
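
A minimal sketch of "List users" and "Create a user" with a `scim2` token, using the standard SCIM 2.0 filter syntax and core User schema. The base URL, support for the `userName` filter, and the set of attributes Zoom requires are assumptions to confirm against the linked reference. The helper names are hypothetical.

```python
import json
from urllib.parse import quote, urlencode
from urllib.request import Request

SCIM_BASE = "https://api.zoom.us/scim2"  # assumed base URL
USER_SCHEMA = "urn:ietf:params:scim:schemas:core:2.0:User"  # SCIM 2.0 core schema


def find_user_request(token, user_name):
    """Hypothetical helper: look up a user by userName (filter support assumed)."""
    # SCIM filter values are JSON strings, so json.dumps handles the quoting.
    query = urlencode({"filter": f"userName eq {json.dumps(user_name)}"}, quote_via=quote)
    return Request(
        f"{SCIM_BASE}/Users?{query}",
        headers={"Authorization": f"Bearer {token}"},
    )


def create_user_request(token, email, given_name, family_name):
    """Hypothetical helper: build a create-user request (attribute set assumed)."""
    body = {
        "schemas": [USER_SCHEMA],
        "userName": email,
        "name": {"givenName": given_name, "familyName": family_name},
        "emails": [{"value": email, "type": "work", "primary": True}],
    }
    return Request(
        f"{SCIM_BASE}/Users",
        data=json.dumps(body).encode("utf-8"),
        headers={
            "Authorization": f"Bearer {token}",
            "Content-Type": "application/json",
        },
        method="POST",
    )
```

Looking a user up before creating one is a common way to avoid duplicate accounts when provisioning.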

## SIP

### sip_phone:master

View and manage sub accounts' SIP phone information

**Associated APIs:**

- [Delete SIP phone](/docs/api/rest/reference/zoom-api/ma/#operation/deleteSIPPhonePhones)
- [Enable SIP phone](/docs/api/rest/reference/zoom-api/ma/#operation/EnableSIPPhonePhones)
- [Update SIP phone](/docs/api/rest/reference/zoom-api/ma/#operation/UpdateSIPPhonePhones)
- [List SIP phones](/docs/api/rest/reference/zoom-api/ma/#operation/ListSIPPhonePhones)

### sip_phone:read:admin

View all users' SIP phone information

**Associated APIs:**

- [List SIP phones](/docs/api/rest/reference/zoom-api/methods/#operation/ListSIPPhonePhones)

### sip_phone:write:admin

View and manage all users' SIP phone information

**Associated APIs:**

- [Delete SIP phone](/docs/api/rest/reference/zoom-api/methods/#operation/deleteSIPPhonePhones)
- [Update SIP phone](/docs/api/rest/reference/zoom-api/methods/#operation/UpdateSIPPhonePhones)
- [Enable SIP phone](/docs/api/rest/reference/zoom-api/methods/#operation/EnableSIPPhonePhones)

### sip_trunk:master

View and manage sub accounts' SIP trunk information

**Associated APIs:**

- [Delete a SIP trunk](/docs/api/rest/reference/zoom-api/ma/#operation/DeleteASIPTrunk)
- [Delete all numbers](/docs/api/rest/reference/zoom-api/ma/#operation/DeleteAllNumbers)
- [Update an internal number](/docs/api/rest/reference/zoom-api/ma/#operation/UpdateAnInternalNumber)
- [Assign SIP trunk configuration](/docs/api/rest/reference/zoom-api/ma/#operation/AssignSIPTrunkConfiguration)
- [Get SIP trunk configuration](/docs/api/rest/reference/zoom-api/ma/#operation/GetSIPTrunkConfiguration)
- [Assign numbers](/docs/api/rest/reference/zoom-api/ma/#operation/AssignNumbers)
- [Delete internal call-out country](/docs/api/rest/reference/zoom-api/ma/#operation/DeleteInternalCall-outCountry)
- [Add internal numbers](/docs/api/rest/reference/zoom-api/ma/#operation/AddInternalNumbers)
- [Delete an internal number](/docs/api/rest/reference/zoom-api/ma/#operation/DeleteAnInternalNumber)
- [List SIP trunks](/docs/api/rest/reference/zoom-api/ma/#operation/ListSIPTrunks)
- [Add internal call-out countries](/docs/api/rest/reference/zoom-api/ma/#operation/AddInternalCall-outCountries)
- [Assign SIP trunks](/docs/api/rest/reference/zoom-api/ma/#operation/AssignSIPTrunks)
- [List SIP trunk numbers](/docs/api/rest/reference/zoom-api/ma/#operation/listSipTrunkNumbers)
- [List internal numbers](/docs/api/rest/reference/zoom-api/ma/#operation/ListInternalNumbers)
- [List internal call-out countries](/docs/api/rest/reference/zoom-api/ma/#operation/ListInternalCall-outCountries)

## SMS

### contact_center_sms:write:admin

Send SMS messages

**Associated APIs:**

- [Send an SMS](/docs/api/rest/reference/contact-center/methods/#operation/contactCenterSMS)

## Scheduler

### scheduler:read

View your scheduler information

**Associated APIs:**

- [List schedules](/docs/api/rest/reference/phone/methods/#operation/list_schedules)
- [List scheduled events](/docs/api/rest/reference/phone/methods/#operation/list_scheduled_events)
- [Get routing response](/docs/api/rest/reference/phone/methods/#operation/Getroutingresponse)
- [List availability](/docs/api/rest/reference/phone/methods/#operation/list_availability)
- [Get scheduled event attendee](/docs/api/rest/reference/phone/methods/#operation/get_scheduled_event_attendee)
- [Report analytics](/docs/api/rest/reference/phone/methods/#operation/report_analytics)
- [List team](/docs/api/rest/reference/phone/methods/#operation/Listteam)
- [Get user](/docs/api/rest/reference/phone/methods/#operation/get_user)
- [Get availability](/docs/api/rest/reference/phone/methods/#operation/get_availability)
- [Get schedules](/docs/api/rest/reference/phone/methods/#operation/get_schedule)
- [Get scheduled events](/docs/api/rest/reference/phone/methods/#operation/get_scheduled_events)

### scheduler:read:admin

View scheduler information

**Associated APIs:**

- [Get availability](/docs/api/rest/reference/phone/methods/#operation/get_availability)
- [Get scheduled event attendee](/docs/api/rest/reference/phone/methods/#operation/get_scheduled_event_attendee)
- [List team](/docs/api/rest/reference/phone/methods/#operation/Listteam)
- [Get schedules](/docs/api/rest/reference/phone/methods/#operation/get_schedule)
- [Get user](/docs/api/rest/reference/phone/methods/#operation/get_user)
- [Get scheduled events](/docs/api/rest/reference/phone/methods/#operation/get_scheduled_events)
- [List schedules](/docs/api/rest/reference/phone/methods/#operation/list_schedules)
- [List scheduled events](/docs/api/rest/reference/phone/methods/#operation/list_scheduled_events)
- [Report analytics](/docs/api/rest/reference/phone/methods/#operation/report_analytics)
- [Get routing response](/docs/api/rest/reference/phone/methods/#operation/Getroutingresponse)
- [List availability](/docs/api/rest/reference/phone/methods/#operation/list_availability)

### scheduler:write

Manage scheduler

**Associated APIs:**

- [Create shares](/docs/api/rest/reference/phone/methods/#operation/create_shares)
- [Delete scheduled events](/docs/api/rest/reference/phone/methods/#operation/delete_scheduled_events)
- [Patch schedules](/docs/api/rest/reference/phone/methods/#operation/patch_schedule)
- [Insert schedules](/docs/api/rest/reference/phone/methods/#operation/insert_schedule)
- [Patch scheduled events](/docs/api/rest/reference/phone/methods/#operation/patch_scheduled_events)
- [Patch availability](/docs/api/rest/reference/phone/methods/#operation/patch_availability)
- [Insert availability](/docs/api/rest/reference/phone/methods/#operation/insert_availability)
- [Delete schedules](/docs/api/rest/reference/phone/methods/#operation/delete_schedules)
- [Delete availability](/docs/api/rest/reference/phone/methods/#operation/delete_availability)
- [Single use link](/docs/api/rest/reference/phone/methods/#operation/single_use_link)

### scheduler:write:admin

Manage scheduler

**Associated APIs:**

- [Insert availability](/docs/api/rest/reference/phone/methods/#operation/insert_availability)
- [Patch availability](/docs/api/rest/reference/phone/methods/#operation/patch_availability)
- [Delete availability](/docs/api/rest/reference/phone/methods/#operation/delete_availability)
- [Delete scheduled events](/docs/api/rest/reference/phone/methods/#operation/delete_scheduled_events)
- [Single use link](/docs/api/rest/reference/phone/methods/#operation/single_use_link)
- [Delete schedules](/docs/api/rest/reference/phone/methods/#operation/delete_schedules)
- [Create shares](/docs/api/rest/reference/phone/methods/#operation/create_shares)
- [Insert schedules](/docs/api/rest/reference/phone/methods/#operation/insert_schedule)
- [Patch scheduled events](/docs/api/rest/reference/phone/methods/#operation/patch_scheduled_events)
- [Patch schedules](/docs/api/rest/reference/phone/methods/#operation/patch_schedule)
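
The four Scheduler scopes vary along two axes: read or write, and with or without the `:admin` suffix. A minimal sketch of choosing between them, using a subset of the operation IDs listed above; `scheduler_scope` is a hypothetical helper, not part of any Zoom SDK.

```python
# Subset of the operation IDs from the Scheduler lists.
READ_OPS = {"list_schedules", "get_schedule", "list_availability", "get_availability"}
WRITE_OPS = {"insert_schedule", "patch_schedule", "delete_schedules", "single_use_link"}


def scheduler_scope(operation: str, admin: bool = False) -> str:
    """Hypothetical helper: return the Scheduler scope that lists `operation`."""
    if operation in READ_OPS:
        scope = "scheduler:read"
    elif operation in WRITE_OPS:
        scope = "scheduler:write"
    else:
        raise ValueError(f"operation not in this subset: {operation}")
    # The admin variants list the same operations under a suffixed name.
    return f"{scope}:admin" if admin else scope


print(scheduler_scope("patch_schedule", admin=True))  # scheduler:write:admin
```

The write scopes above do not list the read operations, so an app that both lists and edits schedules would likely need to request one scope of each kind.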

## Special

### app:deeplink:write

Generate an app deeplink

**Associated APIs:**

- [Generate an app deeplink](/docs/api/rest/reference/marketplace/methods/#operation/generateAppDeeplink)

### app:deeplink:write:admin

Generate an app deeplink

**Associated APIs:**

- [Generate an app deeplink](/docs/api/rest/reference/marketplace/methods/#operation/generateAppDeeplink)

## Special & Chatbot

### app:notification:read

View chat app notifications

**Associated APIs:**

- [Send app notifications](/docs/api/rest/reference/marketplace/methods/#operation/Sendappnotifications)

### app:notification:write

View and manage chat app notifications

**Associated APIs:**

- [Send app notifications](/docs/api/rest/reference/marketplace/methods/#operation/Sendappnotifications)

## Survey Management

### survey:master

View survey information

**Associated APIs:**

- [Get survey info](/docs/api/rest/reference/account/ma/#operation/getSurveyInfo)
- [Get survey answers](/docs/api/rest/reference/account/ma/#operation/getSurveyAnswers)
- [Get survey instances](/docs/api/rest/reference/account/ma/#operation/getSurveyInstancesInfo)
- [Get surveys](/docs/api/rest/reference/account/ma/#operation/getAccountSurveys)

### survey:read:admin

View survey information

**Associated APIs:**

- [Get survey answers](/docs/api/rest/reference/account/methods/#operation/getSurveyAnswers)
- [Get survey info](/docs/api/rest/reference/account/methods/#operation/getSurveyInfo)
- [Get survey instances](/docs/api/rest/reference/account/methods/#operation/getSurveyInstancesInfo)
- [Get surveys](/docs/api/rest/reference/account/methods/#operation/getAccountSurveys)

## TSP

### tsp:master

View and manage sub accounts' TSP account info

**Associated APIs:**

- [Set global dial-in URL for a TSP user](/docs/api/rest/reference/zoom-api/ma/#operation/tspUrlUpdate)
- [Update a TSP account](/docs/api/rest/reference/zoom-api/ma/#operation/userTSPUpdate)
- [Delete a user's TSP account](/docs/api/rest/reference/zoom-api/ma/#operation/userTSPDelete)
- [Get account's TSP information](/docs/api/rest/reference/zoom-api/ma/#operation/tsp)
- [Get a user's TSP account](/docs/api/rest/reference/zoom-api/ma/#operation/userTSP)
- [List user's TSP accounts](/docs/api/rest/reference/zoom-api/ma/#operation/userTSPs)
- [Update an account's TSP information](/docs/api/rest/reference/zoom-api/ma/#operation/tspUpdate)
- [Add a user's TSP account](/docs/api/rest/reference/zoom-api/ma/#operation/userTSPCreate)

### tsp:read

View your TSP account info

**Associated APIs:**

- [List user's TSP accounts](/docs/api/rest/reference/zoom-api/methods/#operation/userTSPs)
- [Get a user's TSP account](/docs/api/rest/reference/zoom-api/methods/#operation/userTSP)

### tsp:read:admin

View TSP info

**Associated APIs:**

- [Get a user's TSP account](/docs/api/rest/reference/zoom-api/methods/#operation/userTSP)
- [List user's TSP accounts](/docs/api/rest/reference/zoom-api/methods/#operation/userTSPs)
- [Get account's TSP information](/docs/api/rest/reference/zoom-api/methods/#operation/tsp)

### tsp:write

View and manage your TSP account info

**Associated APIs:**

- [Delete a user's TSP account](/docs/api/rest/reference/zoom-api/methods/#operation/userTSPDelete)
- [Update a TSP account](/docs/api/rest/reference/zoom-api/methods/#operation/userTSPUpdate)
- [Add a user's TSP account](/docs/api/rest/reference/zoom-api/methods/#operation/userTSPCreate)
- [Set global dial-in URL for a TSP user](/docs/api/rest/reference/zoom-api/methods/#operation/tspUrlUpdate)

### tsp:write:admin

View and manage TSP info

**Associated APIs:**

- [Set global dial-in URL for a TSP user](/docs/api/rest/reference/zoom-api/methods/#operation/tspUrlUpdate)
- [Update an account's TSP information](/docs/api/rest/reference/zoom-api/methods/#operation/tspUpdate)
- [Delete a user's TSP account](/docs/api/rest/reference/zoom-api/methods/#operation/userTSPDelete)
- [Add a user's TSP account](/docs/api/rest/reference/zoom-api/methods/#operation/userTSPCreate)
- [Update a TSP account](/docs/api/rest/reference/zoom-api/methods/#operation/userTSPUpdate)
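
Some TSP operations appear under both the user-level and admin scopes, while the account-level ones (`tsp`, `tspUpdate`) appear only under the admin and master scopes. A minimal sketch of a pre-flight check built from the non-master lists above, assuming the granted scopes are available as a space-separated string (the OAuth 2.0 convention); `can_call` is a hypothetical helper.

```python
# Operation ID -> scopes that list it (the tsp:master variants are omitted).
TSP_SCOPES = {
    "userTSPs": {"tsp:read", "tsp:read:admin"},
    "userTSP": {"tsp:read", "tsp:read:admin"},
    "tsp": {"tsp:read:admin"},
    "userTSPCreate": {"tsp:write", "tsp:write:admin"},
    "userTSPUpdate": {"tsp:write", "tsp:write:admin"},
    "userTSPDelete": {"tsp:write", "tsp:write:admin"},
    "tspUrlUpdate": {"tsp:write", "tsp:write:admin"},
    "tspUpdate": {"tsp:write:admin"},
}


def can_call(operation: str, granted_scope: str) -> bool:
    """Hypothetical helper: True if any granted scope lists `operation`."""
    # Assumption: granted scopes arrive as one space-separated string.
    granted = set(granted_scope.split())
    return bool(TSP_SCOPES[operation] & granted)


print(can_call("userTSPs", "tsp:read user:read"))  # True
print(can_call("tspUpdate", "tsp:write"))  # False
```

A local check like this only mirrors the lists in this reference; the API remains the authority on whether a call is allowed.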

## Tasks

### tasks:delete

Delete the user's tasks

**Associated APIs:**

- [Delete a task](/docs/api/rest/reference/Tasks/methods/#operation/deleteTask)

### tasks:delete:admin

Delete the account's tasks

**Associated APIs:**

- [Delete a task](/docs/api/rest/reference/Tasks/methods/#operation/deleteTask)

### tasks:read

Get the user's tasks

**Associated APIs:**

- [Get task details](/docs/api/rest/reference/Tasks/methods/#operation/getTaskDetail)
- [List tasks](/docs/api/rest/reference/Tasks/methods/#operation/getMyTasks)

### tasks:read:admin

Get the account's tasks

**Associated APIs:**

- [List tasks](/docs/api/rest/reference/Tasks/methods/#operation/getMyTasks)
- [Get task details](/docs/api/rest/reference/Tasks/methods/#operation/getTaskDetail)

### tasks:write

Update or trash tasks

**Associated APIs:**

- [Create a new task](/docs/api/rest/reference/Tasks/methods/#operation/createTask)
- [Update task fields](/docs/api/rest/reference/Tasks/methods/#operation/updateTask)

### tasks:write:admin

Manage the account's tasks

**Associated APIs:**

- [Update task fields](/docs/api/rest/reference/Tasks/methods/#operation/updateTask)

### tasks_assignee:read

View a task's assignees

**Associated APIs:**

- [Get assignees of a task](/docs/api/rest/reference/Tasks/methods/#operation/GetAssigneesOfATask)

### tasks_assignee:read:admin

View the account's task assignees

**Associated APIs:**

- [Get assignees of a task](/docs/api/rest/reference/Tasks/methods/#operation/GetAssigneesOfATask)

### tasks_assignee:write

Add or remove a task's assignees

**Associated APIs:**

- [Add assignees to a task](/docs/api/rest/reference/Tasks/methods/#operation/addTasksAssignees)
- [Remove an assignee from a task](/docs/api/rest/reference/Tasks/methods/#operation/removeTaskAssignee)

### tasks_assignee:write:admin

Add or update task's assignees

**Associated APIs:**

- [Remove an assignee from a task](/docs/api/rest/reference/Tasks/methods/#operation/removeTaskAssignee)
- [Add assignees to a task](/docs/api/rest/reference/Tasks/methods/#operation/addTasksAssignees)

### tasks_collaborator:read

View the user's task collaborator information

**Associated APIs:**

- [Get collaborators of a task](/docs/api/rest/reference/Tasks/methods/#operation/Getcollaboratorsofatask)

### tasks_collaborator:read:admin

View the account's task collaborators

**Associated APIs:**

- [Get collaborators of a task](/docs/api/rest/reference/Tasks/methods/#operation/Getcollaboratorsofatask)

### tasks_collaborator:write

Add or update task's collaborator

**Associated APIs:**

- [Remove a collaborator from a task](/docs/api/rest/reference/Tasks/methods/#operation/removeTaskCollaborator)
- [Add collaborators to a task](/docs/api/rest/reference/Tasks/methods/#operation/addTasksCollaborators)

### tasks_collaborator:write:admin

View and update the account's task collaborator information

**Associated APIs:**

- [Remove a collaborator from a task](/docs/api/rest/reference/Tasks/methods/#operation/removeTaskCollaborator)
- [Add collaborators to a task](/docs/api/rest/reference/Tasks/methods/#operation/addTasksCollaborators)

### tasks_comment:read

View the user's task comments

**Associated APIs:**

- [Get a task's comments](/docs/api/rest/reference/Tasks/methods/#operation/GetAV1TasksComment)

### tasks_comment:read:admin

View the account's task comments

**Associated APIs:**

- [Get a task's comments](/docs/api/rest/reference/Tasks/methods/#operation/GetAV1TasksComment)

### tasks_comment:write

View and manage the user's task comments

**Associated APIs:**

- [Add a comment to a task](/docs/api/rest/reference/Tasks/methods/#operation/addComment)
- [Delete a task's comment](/docs/api/rest/reference/Tasks/methods/#operation/DeleteTaskComment)

### tasks_comment:write:admin

View and manage the account's task comments

**Associated APIs:**

- [Delete a task's comment](/docs/api/rest/reference/Tasks/methods/#operation/DeleteTaskComment)
- [Add a comment to a task](/docs/api/rest/reference/Tasks/methods/#operation/addComment)
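
Tasks permissions are split across several scope families, so one workflow usually needs more than one scope. A minimal sketch that finds the fewest scopes covering a set of operations by brute-force search, using a subset of the lists above; `smallest_scope_set` is a hypothetical helper.

```python
from itertools import combinations

# Subset of the Tasks scopes and the operation IDs each one lists.
TASK_SCOPES = {
    "tasks:read": {"getTaskDetail", "getMyTasks"},
    "tasks:write": {"createTask", "updateTask"},
    "tasks:write:admin": {"updateTask"},
    "tasks:delete": {"deleteTask"},
    "tasks_assignee:write": {"addTasksAssignees", "removeTaskAssignee"},
    "tasks_comment:write": {"addComment", "DeleteTaskComment"},
}


def smallest_scope_set(operations):
    """Hypothetical helper: fewest scopes whose lists cover `operations`."""
    needed = set(operations)
    names = sorted(TASK_SCOPES)
    # Try combinations in increasing size; the first cover found is minimal.
    for size in range(len(names) + 1):
        for combo in combinations(names, size):
            covered = set().union(*(TASK_SCOPES[name] for name in combo))
            if needed <= covered:
                return list(combo)
    raise ValueError("no combination of scopes covers these operations")


print(smallest_scope_set(["createTask", "updateTask", "addComment"]))
# ['tasks:write', 'tasks_comment:write']
```

Note that `createTask` is listed under `tasks:write` but not under `tasks:write:admin`, so the admin scope is not simply a superset in these lists.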

## Tracking Field

### tracking_fields:master

View and manage sub account user tracking fields

**Associated APIs:**

- [Update a tracking field](/docs/api/rest/reference/zoom-api/ma/#operation/trackingfieldUpdate)
- [Get a tracking field](/docs/api/rest/reference/zoom-api/ma/#operation/trackingfieldGet)
- [Create a tracking field](/docs/api/rest/reference/zoom-api/ma/#operation/trackingfieldCreate)
- [List tracking fields](/docs/api/rest/reference/zoom-api/ma/#operation/trackingfieldList)
- [Delete a tracking field](/docs/api/rest/reference/zoom-api/ma/#operation/trackingfieldDelete)

### tracking_fields:read:admin

View all users' tracking fields

**Associated APIs:**

- [List tracking fields](/docs/api/rest/reference/zoom-api/methods/#operation/trackingfieldList)
- [Get a tracking field](/docs/api/rest/reference/zoom-api/methods/#operation/trackingfieldGet)

### tracking_fields:write:admin

View and manage all users' tracking fields

**Associated APIs:**

- [Create a tracking field](/docs/api/rest/reference/zoom-api/methods/#operation/trackingfieldCreate)
- [Update a tracking field](/docs/api/rest/reference/zoom-api/methods/#operation/trackingfieldUpdate)
- [Delete a tracking field](/docs/api/rest/reference/zoom-api/methods/#operation/trackingfieldDelete)
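
The same operation IDs appear under both the `ma` (master account) and `methods` references. A minimal sketch of how the two forms of the list call might differ, assuming the base URL `https://api.zoom.us/v2`, the path `/tracking_fields`, and an `/accounts/{accountId}` prefix for sub accounts; confirm these against the linked pages. The helper name, token, and account ID are hypothetical, and the request is built but not sent.

```python
from typing import Optional
from urllib.parse import quote
from urllib.request import Request

API_BASE = "https://api.zoom.us/v2"  # Assumed base URL.


def list_tracking_fields_request(
    access_token: str, sub_account_id: Optional[str] = None
) -> Request:
    """Hypothetical helper: build (but do not send) a list request."""
    # Assumption: tracking_fields:master calls are prefixed with the sub account ID,
    # while tracking_fields:read:admin calls target the caller's own account.
    prefix = ""
    if sub_account_id:
        prefix = "/accounts/" + quote(sub_account_id, safe="")
    return Request(
        f"{API_BASE}{prefix}/tracking_fields",
        headers={"Authorization": f"Bearer {access_token}"},
        method="GET",
    )


print(list_tracking_fields_request("example-token", "sub123").full_url)
# https://api.zoom.us/v2/accounts/sub123/tracking_fields
```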

## User

### user:master

View and manage sub accounts' user information

**Associated APIs:**

- [Update user settings](/docs/api/rest/reference/user/ma/#operation/userSettingsUpdate)
- [Delete user assistants](/docs/api/rest/reference/user/ma/#operation/userAssistantsDelete)
- [Get user permissions](/docs/api/rest/reference/user/ma/#operation/userPermission)
- [Update a user](/docs/api/rest/reference/user/ma/#operation/userUpdate)
- [Get a user](/docs/api/rest/reference/user/ma/#operation/user)
- [Revoke a user's SSO token](/docs/api/rest/reference/user/ma/#operation/userSSOTokenDelete)
- [Delete a user assistant](/docs/api/rest/reference/user/ma/#operation/userAssistantDelete)
- [Get user summary](/docs/api/rest/reference/user/ma/#operation/userSummary)
- [List users](/docs/api/rest/reference/user/ma/#operation/users)
- [Update a user's email](/docs/api/rest/reference/user/ma/#operation/userEmailUpdate)
- [Delete a user](/docs/api/rest/reference/user/ma/#operation/userDelete)
- [Delete a user's profile picture](/docs/api/rest/reference/user/ma/#operation/userPictureDelete)
- [List user schedulers](/docs/api/rest/reference/user/ma/#operation/userSchedulers)
- [Get user settings](/docs/api/rest/reference/user/ma/#operation/userSettings)
- [Delete a scheduler](/docs/api/rest/reference/user/ma/#operation/userSchedulerDelete)
- [Upload Virtual Background files](/docs/api/rest/reference/user/ma/#operation/uploadVBuser)
- [Add assistants](/docs/api/rest/reference/user/ma/#operation/userAssistantCreate)
- [Bulk update features for users](/docs/api/rest/reference/user/ma/#operation/bulkUpdateFeature)
- [Upload a user's profile picture](/docs/api/rest/reference/user/ma/#operation/userPicture)
- [Delete user schedulers](/docs/api/rest/reference/user/ma/#operation/userSchedulersDelete)
- [Get a user's token](/docs/api/rest/reference/user/ma/#operation/userToken)
- [Update user status](/docs/api/rest/reference/user/ma/#operation/userStatus)
- [Delete Virtual Background files](/docs/api/rest/reference/user/ma/#operation/delUserVB)
- [Create users](/docs/api/rest/reference/user/ma/#operation/userCreate)
- [Update a user's password](/docs/api/rest/reference/user/ma/#operation/userPassword)
- [List user assistants](/docs/api/rest/reference/user/ma/#operation/userAssistants)
- [Switch a user's account](/docs/api/rest/reference/user/ma/#operation/SwitchAUser'sAccount)

### user:read

View your user information

**Associated APIs:**

- [Check a user's PM room](/docs/api/rest/reference/user/methods/#operation/userVanityName)
- [Get user summary](/docs/api/rest/reference/user/methods/#operation/userSummary)
- [List users](/docs/api/rest/reference/user/methods/#operation/users)
- [Get a user's presence status](/docs/api/rest/reference/user/methods/#operation/getUserPresenceStatus)
- [List user schedulers](/docs/api/rest/reference/user/methods/#operation/userSchedulers)
- [List a user's collaboration devices](/docs/api/rest/reference/user/methods/#operation/listCollaborationDevices)
- [Get meeting summary templates](/docs/api/rest/reference/user/methods/#operation/Getmeetingsummarytemplates)
- [Get a user](/docs/api/rest/reference/user/methods/#operation/user)
- [Check a user email](/docs/api/rest/reference/user/methods/#operation/userEmail)
- [Get user permissions](/docs/api/rest/reference/user/methods/#operation/userPermission)
- [Get user settings](/docs/api/rest/reference/user/methods/#operation/userSettings)
- [Get collaboration device detail](/docs/api/rest/reference/user/methods/#operation/getCollaborationDevice)
- [Get meeting template detail](/docs/api/rest/reference/user/methods/#operation/getUserMeetingTemplates)
- [List user assistants](/docs/api/rest/reference/user/methods/#operation/userAssistants)
- [Get a user's token](/docs/api/rest/reference/user/methods/#operation/userToken)

### user:read:admin

View all user information

**Associated APIs:**

- [Get a user's token](/docs/api/rest/reference/user/methods/#operation/userToken)
- [Get a user's presence status](/docs/api/rest/reference/user/methods/#operation/getUserPresenceStatus)
- [List users](/docs/api/rest/reference/user/methods/#operation/users)
- [Get user settings](/docs/api/rest/reference/user/methods/#operation/userSettings)
- [Get collaboration device detail](/docs/api/rest/reference/user/methods/#operation/getCollaborationDevice)
- [Get a user](/docs/api/rest/reference/user/methods/#operation/user)
- [List a user's collaboration devices](/docs/api/rest/reference/user/methods/#operation/listCollaborationDevices)
- [List user assistants](/docs/api/rest/reference/user/methods/#operation/userAssistants)
- [List user schedulers](/docs/api/rest/reference/user/methods/#operation/userSchedulers)
- [Get user summary](/docs/api/rest/reference/user/methods/#operation/userSummary)
- [Get user permissions](/docs/api/rest/reference/user/methods/#operation/userPermission)
- [Get meeting template detail](/docs/api/rest/reference/user/methods/#operation/getUserMeetingTemplates)
- [Check a user's PM room](/docs/api/rest/reference/user/methods/#operation/userVanityName)
- [Get meeting summary templates](/docs/api/rest/reference/user/methods/#operation/Getmeetingsummarytemplates)
- [Check a user email](/docs/api/rest/reference/user/methods/#operation/userEmail)

### user:write

View and manage your user information

**Associated APIs:**

- [Update a user's presence status](/docs/api/rest/reference/user/methods/#operation/updatePresenceStatus)
- [List user assistants](/docs/api/rest/reference/user/methods/#operation/userAssistants)
- [Add assistants](/docs/api/rest/reference/user/methods/#operation/userAssistantCreate)
- [Get collaboration device detail](/docs/api/rest/reference/user/methods/#operation/getCollaborationDevice)
- [Delete a user assistant](/docs/api/rest/reference/user/methods/#operation/userAssistantDelete)
- [Get a user](/docs/api/rest/reference/user/methods/#operation/user)
- [Delete user assistants](/docs/api/rest/reference/user/methods/#operation/userAssistantsDelete)
- [Update a user's password](/docs/api/rest/reference/user/methods/#operation/userPassword)
- [Check a user's PM room](/docs/api/rest/reference/user/methods/#operation/userVanityName)
- [Create users](/docs/api/rest/reference/user/methods/#operation/userCreate)
- [Get a user's token](/docs/api/rest/reference/user/methods/#operation/userToken)
- [Bulk update features for users](/docs/api/rest/reference/user/methods/#operation/bulkUpdateFeature)
- [Delete Virtual Background files](/docs/api/rest/reference/user/methods/#operation/delUserVB)
- [Delete user schedulers](/docs/api/rest/reference/user/methods/#operation/userSchedulersDelete)
- [List users](/docs/api/rest/reference/user/methods/#operation/users)
- [Get user summary](/docs/api/rest/reference/user/methods/#operation/userSummary)
- [Update user status](/docs/api/rest/reference/user/methods/#operation/userStatus)
- [List a user's collaboration devices](/docs/api/rest/reference/user/methods/#operation/listCollaborationDevices)
- [Upload a user's profile picture](/docs/api/rest/reference/user/methods/#operation/userPicture)
- [Get user permissions](/docs/api/rest/reference/user/methods/#operation/userPermission)
- [List user schedulers](/docs/api/rest/reference/user/methods/#operation/userSchedulers)
- [Update user settings](/docs/api/rest/reference/user/methods/#operation/userSettingsUpdate)
- [Delete a user's profile picture](/docs/api/rest/reference/user/methods/#operation/userPictureDelete)
- [Check a user email](/docs/api/rest/reference/user/methods/#operation/userEmail)
- [Upload Virtual Background files](/docs/api/rest/reference/user/methods/#operation/uploadVBuser)
- [Delete a user](/docs/api/rest/reference/user/methods/#operation/userDelete)
- [Delete a scheduler](/docs/api/rest/reference/user/methods/#operation/userSchedulerDelete)
- [Get user settings](/docs/api/rest/reference/user/methods/#operation/userSettings)
- [Update a user](/docs/api/rest/reference/user/methods/#operation/userUpdate)
- [Revoke a user's SSO token](/docs/api/rest/reference/user/methods/#operation/userSSOTokenDelete)
- [Update a user's email](/docs/api/rest/reference/user/methods/#operation/userEmailUpdate)

### user:write:admin

View user information and manage users

**Associated APIs:**

- [List user assistants](/docs/api/rest/reference/user/methods/#operation/userAssistants)
- [Update a user's presence status](/docs/api/rest/reference/user/methods/#operation/updatePresenceStatus)
- [Delete a user's profile picture](/docs/api/rest/reference/user/methods/#operation/userPictureDelete)
- [Check a user email](/docs/api/rest/reference/user/methods/#operation/userEmail)
- [Create users](/docs/api/rest/reference/user/methods/#operation/userCreate)
- [Delete Virtual Background files](/docs/api/rest/reference/user/methods/#operation/delUserVB)
- [Get a user's token](/docs/api/rest/reference/user/methods/#operation/userToken)
- [Delete a user](/docs/api/rest/reference/user/methods/#operation/userDelete)
- [Delete a user assistant](/docs/api/rest/reference/user/methods/#operation/userAssistantDelete)
- [Check a user's PM room](/docs/api/rest/reference/user/methods/#operation/userVanityName)
- [Get user settings](/docs/api/rest/reference/user/methods/#operation/userSettings)
- [Delete user schedulers](/docs/api/rest/reference/user/methods/#operation/userSchedulersDelete)
- [Get user summary](/docs/api/rest/reference/user/methods/#operation/userSummary)
- [Update user status](/docs/api/rest/reference/user/methods/#operation/userStatus)
- [Update a user's email](/docs/api/rest/reference/user/methods/#operation/userEmailUpdate)
- [Update a user's password](/docs/api/rest/reference/user/methods/#operation/userPassword)
- [Bulk update features for users](/docs/api/rest/reference/user/methods/#operation/bulkUpdateFeature)
- [Revoke a user's SSO token](/docs/api/rest/reference/user/methods/#operation/userSSOTokenDelete)
- [Upload Virtual Background files](/docs/api/rest/reference/user/methods/#operation/uploadVBuser)
- [Get user permissions](/docs/api/rest/reference/user/methods/#operation/userPermission)
- [Update a user](/docs/api/rest/reference/user/methods/#operation/userUpdate)
- [Get collaboration device detail](/docs/api/rest/reference/user/methods/#operation/getCollaborationDevice)
- [Update user settings](/docs/api/rest/reference/user/methods/#operation/userSettingsUpdate)
- [Delete a scheduler](/docs/api/rest/reference/user/methods/#operation/userSchedulerDelete)
- [Delete user assistants](/docs/api/rest/reference/user/methods/#operation/userAssistantsDelete)
- [Add assistants](/docs/api/rest/reference/user/methods/#operation/userAssistantCreate)
- [List a user's collaboration devices](/docs/api/rest/reference/user/methods/#operation/listCollaborationDevices)
- [Get a user](/docs/api/rest/reference/user/methods/#operation/user)
- [List users](/docs/api/rest/reference/user/methods/#operation/users)
- [List user schedulers](/docs/api/rest/reference/user/methods/#operation/userSchedulers)
- [Upload a user's profile picture](/docs/api/rest/reference/user/methods/#operation/userPicture)

### user_info:read

View user info

**Associated APIs:**

- [Get a user](/docs/api/rest/reference/user/methods/#operation/user)

### user_profile

View your profile information

**Associated APIs:**

- [Get a user's token](/docs/api/rest/reference/user/methods/#operation/userToken)
- [List user schedulers](/docs/api/rest/reference/user/methods/#operation/userSchedulers)
- [Get user permissions](/docs/api/rest/reference/user/methods/#operation/userPermission)
- [Get a user](/docs/api/rest/reference/user/methods/#operation/user)
- [List user assistants](/docs/api/rest/reference/user/methods/#operation/userAssistants)

### user_zak:read

View the user's ZAK token

**Associated APIs:**

- [Get the user's ZAK](/docs/api/rest/reference/user/methods/#operation/userZak)
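
A minimal sketch of retrieving a ZAK with an access token that carries `user_zak:read`, assuming the endpoint `https://api.zoom.us/v2/users/me/zak` and a JSON response with a `token` field; verify both against the linked page. `fetch_zak` and `fake_opener` are hypothetical, and the stubbed response lets the example run offline.

```python
import io
import json
from urllib.request import Request, urlopen

ZAK_URL = "https://api.zoom.us/v2/users/me/zak"  # Assumed endpoint.


def fetch_zak(access_token, opener=urlopen):
    """Hypothetical helper: request the ZAK and return its value."""
    request = Request(ZAK_URL, headers={"Authorization": f"Bearer {access_token}"})
    with opener(request, timeout=10) as response:
        # Assumption: the ZAK is returned in a top-level "token" field.
        return json.load(response)["token"]


def fake_opener(request, timeout):
    """Hypothetical stub that returns a canned body instead of calling the API."""
    return io.BytesIO(b'{"token": "example-zak"}')


print(fetch_zak("example-token", opener=fake_opener))  # example-zak
```

Treat the returned ZAK as a credential and keep it out of logs.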

## Visitor Management

### visitor_management:read

View visitor management information

**Associated APIs:**

- [Get a list of visitors by location](/docs/api/rest/reference/zoom-rooms/methods/#operation/invitationList)
- [Invitation details by invitationID](/docs/api/rest/reference/zoom-rooms/methods/#operation/getInvitation)

### visitor_management:write

Update visitor management information

**Associated APIs:**

- [Delete an invitation](/docs/api/rest/reference/zoom-rooms/methods/#operation/deleteInvitation)
- [Update an invitation](/docs/api/rest/reference/zoom-rooms/methods/#operation/updateInvitation)
- [Check in a visitor](/docs/api/rest/reference/zoom-rooms/methods/#operation/checkinVisitor)

### visitor_management:write:admin

Update visitor management information

**Associated APIs:**

- [Send an invitation](/docs/api/rest/reference/zoom-rooms/methods/#operation/createInvitation)

## Webinar

### webinar:master

View and manage webinars for sub account users

**Associated APIs:**

- [Get webinar tracking sources](/docs/api/rest/reference/zoom-api/ma/#operation/getTrackingSources)
- [Delete a webinar survey](/docs/api/rest/reference/zoom-api/ma/#operation/webinarSurveyDelete)
- [List past webinar instances](/docs/api/rest/reference/zoom-api/ma/#operation/pastWebinars)
- [Remove all panelists](/docs/api/rest/reference/zoom-api/ma/#operation/webinarPanelistsDelete)
- [Get a webinar poll](/docs/api/rest/reference/zoom-api/ma/#operation/webinarPollGet)
- [Update a webinar's branding name tag](/docs/api/rest/reference/zoom-api/ma/#operation/updateWebinarBrandingNameTag)
- [Delete a webinar's branding wallpaper](/docs/api/rest/reference/zoom-api/ma/#operation/deleteWebinarBrandingWallpaper)
- [Set webinar's default branding virtual background](/docs/api/rest/reference/zoom-api/ma/#operation/setWebinarBrandingVB)
- [Delete a webinar registrant](/docs/api/rest/reference/zoom-api/ma/#operation/deleteWebinarRegistrant)
- [Get a webinar](/docs/api/rest/reference/zoom-api/ma/#operation/webinar)
- [List webinar templates](/docs/api/rest/reference/zoom-api/ma/#operation/listWebinarTemplates)
- [Update a webinar](/docs/api/rest/reference/zoom-api/ma/#operation/webinarUpdate)
- [Delete a webinar poll](/docs/api/rest/reference/zoom-api/ma/#operation/webinarPollDelete)
- [Get webinar's session branding](/docs/api/rest/reference/zoom-api/ma/#operation/getWebinarBranding)
- [Upload a webinar's branding wallpaper](/docs/api/rest/reference/zoom-api/ma/#operation/uploadWebinarBrandingWallpaper)
- [Delete a webinar](/docs/api/rest/reference/zoom-api/ma/#operation/webinarDelete)
- [Get webinar's token](/docs/api/rest/reference/zoom-api/ma/#operation/webinarToken)
- [Update a webinar survey](/docs/api/rest/reference/zoom-api/ma/#operation/webinarSurveyUpdate)
- [List webinars](/docs/api/rest/reference/zoom-api/ma/#operation/webinars)
- [Add a webinar registrant](/docs/api/rest/reference/zoom-api/ma/#operation/webinarRegistrantCreate)
- [Update registrant's status](/docs/api/rest/reference/zoom-api/ma/#operation/webinarRegistrantStatus)
- [Update a live stream](/docs/api/rest/reference/zoom-api/ma/#operation/webinarLiveStreamUpdate)
- [List a webinar's polls](/docs/api/rest/reference/zoom-api/ma/#operation/webinarPolls)
- [Delete a webinar's branding name tag](/docs/api/rest/reference/zoom-api/ma/#operation/deleteWebinarBrandingNameTag)
- [Get a webinar survey](/docs/api/rest/reference/zoom-api/ma/#operation/webinarSurveyGet)
- [Create a webinar](/docs/api/rest/reference/zoom-api/ma/#operation/webinarCreate)
- [List webinar registrants](/docs/api/rest/reference/zoom-api/ma/#operation/webinarRegistrants)
- [Upload a webinar's branding virtual background](/docs/api/rest/reference/zoom-api/ma/#operation/uploadWebinarBrandingVB)
- [Update registration questions](/docs/api/rest/reference/zoom-api/ma/#operation/webinarRegistrantQuestionUpdate)
- [Perform batch registration](/docs/api/rest/reference/zoom-api/ma/#operation/addBatchWebinarRegistrants)
- [Get a webinar registrant](/docs/api/rest/reference/zoom-api/ma/#operation/webinarRegistrantGet)
- [Add panelists](/docs/api/rest/reference/zoom-api/ma/#operation/webinarPanelistCreate)
- [Remove a panelist](/docs/api/rest/reference/zoom-api/ma/#operation/webinarPanelistDelete)
- [Update a webinar poll](/docs/api/rest/reference/zoom-api/ma/#operation/webinarPollUpdate)
- [Create a webinar template](/docs/api/rest/reference/zoom-api/ma/#operation/webinarTemplateCreate)
- [List registration questions](/docs/api/rest/reference/zoom-api/ma/#operation/webinarRegistrantsQuestionsGet)
- [Create a webinar's branding name tag](/docs/api/rest/reference/zoom-api/ma/#operation/createWebinarBrandingNameTag)
- [Create webinar's invite links](/docs/api/rest/reference/zoom-api/ma/#operation/webinarInviteLinksCreate)
- [Update live stream status](/docs/api/rest/reference/zoom-api/ma/#operation/webinarLiveStreamStatusUpdate)
- [Get webinar absentees](/docs/api/rest/reference/zoom-api/ma/#operation/webinarAbsentees)
- [List panelists](/docs/api/rest/reference/zoom-api/ma/#operation/webinarPanelists)
- [Create a webinar's poll](/docs/api/rest/reference/zoom-api/ma/#operation/webinarPollCreate)
- [Delete a webinar's branding virtual backgrounds](/docs/api/rest/reference/zoom-api/ma/#operation/deleteWebinarBrandingVB)
- [Get live stream details](/docs/api/rest/reference/zoom-api/ma/#operation/getWebinarLiveStreamDetails)
- [Update webinar status](/docs/api/rest/reference/zoom-api/ma/#operation/webinarStatus)

### webinar:read

View your webinars

**Associated APIs:**

- [Get webinar's token](/docs/api/rest/reference/zoom-api/methods/#operation/webinarToken)
- [Get a webinar registrant](/docs/api/rest/reference/zoom-api/methods/#operation/webinarRegistrantGet)
- [List webinars](/docs/api/rest/reference/zoom-api/methods/#operation/webinars)
- [Get a webinar poll](/docs/api/rest/reference/zoom-api/methods/#operation/webinarPollGet)
- [Get a webinar](/docs/api/rest/reference/zoom-api/methods/#operation/webinar)
- [Get webinar's session branding](/docs/api/rest/reference/zoom-api/methods/#operation/getWebinarBranding)
- [Get a webinar survey](/docs/api/rest/reference/zoom-api/methods/#operation/webinarSurveyGet)
- [Get webinar tracking sources](/docs/api/rest/reference/zoom-api/methods/#operation/getTrackingSources)
- [Get live stream details](/docs/api/rest/reference/zoom-api/methods/#operation/getWebinarLiveStreamDetails)
- [List webinar registrants](/docs/api/rest/reference/zoom-api/methods/#operation/webinarRegistrants)
- [List a webinar's polls](/docs/api/rest/reference/zoom-api/methods/#operation/webinarPolls)
- [List webinar templates](/docs/api/rest/reference/zoom-api/methods/#operation/listWebinarTemplates)
- [List registration questions](/docs/api/rest/reference/zoom-api/methods/#operation/webinarRegistrantsQuestionsGet)
- [List past webinar poll results](/docs/api/rest/reference/zoom-api/methods/#operation/listPastWebinarPollResults)
- [List webinar participants](/docs/api/rest/reference/zoom-api/methods/#operation/listWebinarParticipants)
- [List past webinar instances](/docs/api/rest/reference/zoom-api/methods/#operation/pastWebinars)
- [List panelists](/docs/api/rest/reference/zoom-api/methods/#operation/webinarPanelists)
- [Get webinar absentees](/docs/api/rest/reference/zoom-api/methods/#operation/webinarAbsentees)
- [List Q&As of a past webinar](/docs/api/rest/reference/zoom-api/methods/#operation/listPastWebinarQA)

### webinar:read:admin

View all users' webinars

**Associated APIs:**

- [Get webinar's session branding](/docs/api/rest/reference/zoom-api/methods/#operation/getWebinarBranding)
- [List panelists](/docs/api/rest/reference/zoom-api/methods/#operation/webinarPanelists)
- [List Q&As of a past webinar](/docs/api/rest/reference/zoom-api/methods/#operation/listPastWebinarQA)
- [Get webinar absentees](/docs/api/rest/reference/zoom-api/methods/#operation/webinarAbsentees)
- [List webinar participants](/docs/api/rest/reference/zoom-api/methods/#operation/listWebinarParticipants)
- [List registration questions](/docs/api/rest/reference/zoom-api/methods/#operation/webinarRegistrantsQuestionsGet)
- [List webinar templates](/docs/api/rest/reference/zoom-api/methods/#operation/listWebinarTemplates)
- [List past webinar instances](/docs/api/rest/reference/zoom-api/methods/#operation/pastWebinars)
- [List a webinar's polls](/docs/api/rest/reference/zoom-api/methods/#operation/webinarPolls)
- [Get a webinar survey](/docs/api/rest/reference/zoom-api/methods/#operation/webinarSurveyGet)
- [List webinar registrants](/docs/api/rest/reference/zoom-api/methods/#operation/webinarRegistrants)
- [Get a webinar poll](/docs/api/rest/reference/zoom-api/methods/#operation/webinarPollGet)
- [Get a webinar registrant](/docs/api/rest/reference/zoom-api/methods/#operation/webinarRegistrantGet)
- [Get a webinar](/docs/api/rest/reference/zoom-api/methods/#operation/webinar)
- [Get webinar tracking sources](/docs/api/rest/reference/zoom-api/methods/#operation/getTrackingSources)
- [List webinars](/docs/api/rest/reference/zoom-api/methods/#operation/webinars)
- [List past webinar poll results](/docs/api/rest/reference/zoom-api/methods/#operation/listPastWebinarPollResults)
- [Get live stream details](/docs/api/rest/reference/zoom-api/methods/#operation/getWebinarLiveStreamDetails)
- [Get webinar's token](/docs/api/rest/reference/zoom-api/methods/#operation/webinarToken)
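
`webinar:read` and `webinar:read:admin` list the same APIs; the difference is whose webinars the token can reach. A minimal sketch of a pre-flight check for "List webinars", assuming the base URL `https://api.zoom.us/v2`, the path `/users/{userId}/webinars`, and the `me` alias for the authorizing user (none of these appear on this page, so confirm them in the API reference). The helper `list_webinars_request` is hypothetical and considers only the two read scopes.

```python
from urllib.parse import quote
from urllib.request import Request

# Assumption: the base URL is not stated on this page.
API_BASE = "https://api.zoom.us/v2"


def list_webinars_request(token, granted_scope, user_id="me"):
    """Hypothetical helper: build (but do not send) a "List webinars" request."""
    # OAuth 2.0 reports granted scopes as one space-delimited string.
    granted = set(granted_scope.split())
    if user_id == "me":
        # Assumption: "me" is the authorizing user, so either read scope fits.
        accepted = {"webinar:read", "webinar:read:admin"}
    else:
        # Another user's webinars fall under the admin variant.
        accepted = {"webinar:read:admin"}
    if not granted & accepted:
        raise PermissionError(f"token needs one of: {sorted(accepted)}")
    # Assumption: endpoint path; the user ID is percent-encoded.
    url = f"{API_BASE}/users/{quote(user_id, safe='')}/webinars"
    return Request(url, headers={"Authorization": f"Bearer {token}"})
```

A local check like this only produces an earlier, clearer error; the API response remains the authority on what a token may access.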

### webinar:write

View and manage your webinars

**Associated APIs:**

- [Delete a webinar's branding wallpaper](/docs/api/rest/reference/zoom-api/methods/#operation/deleteWebinarBrandingWallpaper)
- [Update a webinar's branding name tag](/docs/api/rest/reference/zoom-api/methods/#operation/updateWebinarBrandingNameTag)
- [Set webinar's default branding virtual background](/docs/api/rest/reference/zoom-api/methods/#operation/setWebinarBrandingVB)
- [Update a webinar poll](/docs/api/rest/reference/zoom-api/methods/#operation/webinarPollUpdate)
- [Create a webinar's branding name tag](/docs/api/rest/reference/zoom-api/methods/#operation/createWebinarBrandingNameTag)
- [Add a webinar registrant](/docs/api/rest/reference/zoom-api/methods/#operation/webinarRegistrantCreate)
- [Upload a webinar's branding virtual background](/docs/api/rest/reference/zoom-api/methods/#operation/uploadWebinarBrandingVB)
- [Remove all panelists](/docs/api/rest/reference/zoom-api/methods/#operation/webinarPanelistsDelete)
- [Delete a webinar's branding name tag](/docs/api/rest/reference/zoom-api/methods/#operation/deleteWebinarBrandingNameTag)
- [Create webinar's invite links](/docs/api/rest/reference/zoom-api/methods/#operation/webinarInviteLinksCreate)
- [Update a webinar](/docs/api/rest/reference/zoom-api/methods/#operation/webinarUpdate)
- [Delete a webinar poll](/docs/api/rest/reference/zoom-api/methods/#operation/webinarPollDelete)
- [Delete a webinar survey](/docs/api/rest/reference/zoom-api/methods/#operation/webinarSurveyDelete)
- [Add panelists](/docs/api/rest/reference/zoom-api/methods/#operation/webinarPanelistCreate)
- [Update registration questions](/docs/api/rest/reference/zoom-api/methods/#operation/webinarRegistrantQuestionUpdate)
- [Delete a webinar](/docs/api/rest/reference/zoom-api/methods/#operation/webinarDelete)
- [Update a webinar survey](/docs/api/rest/reference/zoom-api/methods/#operation/webinarSurveyUpdate)
- [Update a live stream](/docs/api/rest/reference/zoom-api/methods/#operation/webinarLiveStreamUpdate)
- [Remove a panelist](/docs/api/rest/reference/zoom-api/methods/#operation/webinarPanelistDelete)
- [Create a webinar template](/docs/api/rest/reference/zoom-api/methods/#operation/webinarTemplateCreate)
- [Create a webinar's poll](/docs/api/rest/reference/zoom-api/methods/#operation/webinarPollCreate)
- [Create a webinar](/docs/api/rest/reference/zoom-api/methods/#operation/webinarCreate)
- [Update registrant's status](/docs/api/rest/reference/zoom-api/methods/#operation/webinarRegistrantStatus)
- [Upload a webinar's branding wallpaper](/docs/api/rest/reference/zoom-api/methods/#operation/uploadWebinarBrandingWallpaper)
- [Update webinar status](/docs/api/rest/reference/zoom-api/methods/#operation/webinarStatus)
- [Delete a webinar's branding virtual backgrounds](/docs/api/rest/reference/zoom-api/methods/#operation/deleteWebinarBrandingVB)
- [Delete a live webinar message](/docs/api/rest/reference/zoom-api/methods/#operation/deleteWebinarChatMessageById)
- [Delete a webinar registrant](/docs/api/rest/reference/zoom-api/methods/#operation/deleteWebinarRegistrant)
- [Update live stream status](/docs/api/rest/reference/zoom-api/methods/#operation/webinarLiveStreamStatusUpdate)
- [Perform batch registration](/docs/api/rest/reference/zoom-api/methods/#operation/addBatchWebinarRegistrants)

### webinar:write:admin

View and manage all users' webinars

**Associated APIs:**

- [Remove all panelists](/docs/api/rest/reference/zoom-api/methods/#operation/webinarPanelistsDelete)
- [Delete a webinar registrant](/docs/api/rest/reference/zoom-api/methods/#operation/deleteWebinarRegistrant)
- [Delete a webinar poll](/docs/api/rest/reference/zoom-api/methods/#operation/webinarPollDelete)
- [Delete a webinar's branding wallpaper](/docs/api/rest/reference/zoom-api/methods/#operation/deleteWebinarBrandingWallpaper)
- [Set webinar's default branding virtual background](/docs/api/rest/reference/zoom-api/methods/#operation/setWebinarBrandingVB)
- [Update live stream status](/docs/api/rest/reference/zoom-api/methods/#operation/webinarLiveStreamStatusUpdate)
- [Delete a webinar survey](/docs/api/rest/reference/zoom-api/methods/#operation/webinarSurveyDelete)
- [Update a webinar](/docs/api/rest/reference/zoom-api/methods/#operation/webinarUpdate)
- [Delete a webinar's branding virtual backgrounds](/docs/api/rest/reference/zoom-api/methods/#operation/deleteWebinarBrandingVB)
- [Create a webinar's poll](/docs/api/rest/reference/zoom-api/methods/#operation/webinarPollCreate)
- [Update webinar status](/docs/api/rest/reference/zoom-api/methods/#operation/webinarStatus)
- [Update registrant's status](/docs/api/rest/reference/zoom-api/methods/#operation/webinarRegistrantStatus)
- [Upload a webinar's branding virtual background](/docs/api/rest/reference/zoom-api/methods/#operation/uploadWebinarBrandingVB)
- [Delete a webinar's branding name tag](/docs/api/rest/reference/zoom-api/methods/#operation/deleteWebinarBrandingNameTag)
- [Create a webinar](/docs/api/rest/reference/zoom-api/methods/#operation/webinarCreate)
- [Create a webinar's branding name tag](/docs/api/rest/reference/zoom-api/methods/#operation/createWebinarBrandingNameTag)
- [Delete a live webinar message](/docs/api/rest/reference/zoom-api/methods/#operation/deleteWebinarChatMessageById)
- [Create webinar's invite links](/docs/api/rest/reference/zoom-api/methods/#operation/webinarInviteLinksCreate)
- [Update registration questions](/docs/api/rest/reference/zoom-api/methods/#operation/webinarRegistrantQuestionUpdate)
- [Perform batch registration](/docs/api/rest/reference/zoom-api/methods/#operation/addBatchWebinarRegistrants)
- [Add panelists](/docs/api/rest/reference/zoom-api/methods/#operation/webinarPanelistCreate)
- [Update a webinar poll](/docs/api/rest/reference/zoom-api/methods/#operation/webinarPollUpdate)
- [Remove a panelist](/docs/api/rest/reference/zoom-api/methods/#operation/webinarPanelistDelete)
- [Delete a webinar](/docs/api/rest/reference/zoom-api/methods/#operation/webinarDelete)
- [Update a webinar survey](/docs/api/rest/reference/zoom-api/methods/#operation/webinarSurveyUpdate)
- [Upload a webinar's branding wallpaper](/docs/api/rest/reference/zoom-api/methods/#operation/uploadWebinarBrandingWallpaper)
- [Create a webinar template](/docs/api/rest/reference/zoom-api/methods/#operation/webinarTemplateCreate)
- [Add a webinar registrant](/docs/api/rest/reference/zoom-api/methods/#operation/webinarRegistrantCreate)
- [Update a webinar's branding name tag](/docs/api/rest/reference/zoom-api/methods/#operation/updateWebinarBrandingNameTag)
- [Update a live stream](/docs/api/rest/reference/zoom-api/methods/#operation/webinarLiveStreamUpdate)

### webinar:write:admin:sip_dialing

Get CRC dial string with passcode

**Associated APIs:**

- [Get a webinar SIP URI with passcode](/docs/api/rest/reference/zoom-api/methods/#operation/getWebinarSipDialingWithPasscode)

### webinar:write:sip_dialing

Get CRC dial string with passcode

**Associated APIs:**

- [Get a webinar SIP URI with passcode](/docs/api/rest/reference/zoom-api/methods/#operation/getWebinarSipDialingWithPasscode)

### webinar_token:read:admin:live_streaming

View live streaming webinar token information

**Associated APIs:**

- [Get a webinar's join token for live streaming](/docs/api/rest/reference/zoom-api/methods/#operation/webinarLiveStreamingJoinToken)

### webinar_token:read:admin:local_archiving

View local archiving webinar token information

**Associated APIs:**

- [Get a webinar's archive token for local archiving](/docs/api/rest/reference/zoom-api/methods/#operation/webinarLocalArchivingArchiveToken)

### webinar_token:read:admin:local_recording

View local recording webinar token information for the account's users

**Associated APIs:**

- [Get a webinar's join token for local recording](/docs/api/rest/reference/zoom-api/methods/#operation/webinarLocalRecordingJoinToken)

### webinar_token:read:live_streaming

View live streaming webinar token information

**Associated APIs:**

- [Get a webinar's join token for live streaming](/docs/api/rest/reference/zoom-api/methods/#operation/webinarLiveStreamingJoinToken)

### webinar_token:read:local_recording

View a user's local recording webinar token information

**Associated APIs:**

- [Get a webinar's join token for local recording](/docs/api/rest/reference/zoom-api/methods/#operation/webinarLocalRecordingJoinToken)
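
The webinar scope names above appear to follow the pattern `resource:access[:admin][:qualifier]`, as in `webinar_token:read:admin:live_streaming`. That pattern is inferred from the names on this page rather than from a published grammar. A minimal sketch that splits a name along those lines; `Scope`, its field names, and `parse_scope` are hypothetical.

```python
from typing import NamedTuple, Optional


class Scope(NamedTuple):
    """Hypothetical view of a classic scope name."""
    resource: str             # e.g. "webinar_token"
    access: str               # e.g. "read" or "write"
    admin: bool               # True when the third segment is "admin"
    qualifier: Optional[str]  # e.g. "live_streaming", or None


def parse_scope(name):
    # Assumption: names follow resource:access[:admin][:qualifier].
    resource, access, *rest = name.split(":")
    admin = bool(rest) and rest[0] == "admin"
    if admin:
        rest = rest[1:]
    # Any remaining segments form the qualifier; an empty string becomes None.
    return Scope(resource, access, admin, ":".join(rest) or None)


print(parse_scope("webinar_token:read:admin:live_streaming"))
```

The sketch gives `master` no special meaning: `account:master` parses with `master` as the access segment, and `clips:read:master` with `master` as the qualifier.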

## Whiteboard

### whiteboard:read

View your whiteboards

**Associated APIs:**

- [List all whiteboards](/docs/api/rest/reference/Whiteboard/methods/#operation/ListWhiteboards)
- [Get a whiteboard](/docs/api/rest/reference/Whiteboard/methods/#operation/GetAWhiteboard)

### whiteboard:read:admin

View the account's whiteboards

**Associated APIs:**

- [List all whiteboards](/docs/api/rest/reference/Whiteboard/methods/#operation/ListWhiteboards)
- [Get a whiteboard](/docs/api/rest/reference/Whiteboard/methods/#operation/GetAWhiteboard)

### whiteboard:write

Update or trash your whiteboards

**Associated APIs:**

- [Delete a whiteboard](/docs/api/rest/reference/Whiteboard/methods/#operation/DeleteAWhiteboard)
- [Create a new whiteboard](/docs/api/rest/reference/Whiteboard/methods/#operation/newWhiteboardCreate)

### whiteboard:write:admin

Update or trash my whiteboard

**Associated APIs:**

- [Update whiteboard basic information](/docs/api/rest/reference/Whiteboard/methods/#operation/UpdateAWhiteboardMetadata)
- [Delete a whiteboard](/docs/api/rest/reference/Whiteboard/methods/#operation/DeleteAWhiteboard)
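
As listed here, `whiteboard:write:admin` is not a superset of `whiteboard:write`: creating a whiteboard appears only under the user-level scope, and updating basic information only under the admin scope. A small reverse lookup can surface such gaps. The operation IDs come from the links above; the table name and `scopes_for` are hypothetical, and the sketch assumes these lists are complete.

```python
# Operation IDs copied from the link anchors above.
# Assumption: these lists are complete and current.
WHITEBOARD_SCOPES = {
    "whiteboard:read": {"ListWhiteboards", "GetAWhiteboard"},
    "whiteboard:read:admin": {"ListWhiteboards", "GetAWhiteboard"},
    "whiteboard:write": {"DeleteAWhiteboard", "newWhiteboardCreate"},
    "whiteboard:write:admin": {"UpdateAWhiteboardMetadata", "DeleteAWhiteboard"},
}


def scopes_for(operation_id):
    """Hypothetical helper: return every scope that lists the operation."""
    return sorted(
        scope for scope, ops in WHITEBOARD_SCOPES.items() if operation_id in ops
    )


print(scopes_for("newWhiteboardCreate"))  # ['whiteboard:write']
```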

### whiteboard_collaborator:read:admin

View the account's whiteboard collaborator information

**Associated APIs:**

- [Get collaborators of a whiteboard](/docs/api/rest/reference/Whiteboard/methods/#operation/GetAWhiteboardCollaborator)

### whiteboard_collaborator:write:admin

View and manage the account's whiteboard collaborator information

**Associated APIs:**

- [Update whiteboard collaborators](/docs/api/rest/reference/Whiteboard/methods/#operation/UpdateAWhiteboardCollaborator)
- [Share a whiteboard to new users or team chat channels](/docs/api/rest/reference/Whiteboard/methods/#operation/AddAWhiteboardCollaborator)
- [Remove the collaborator from a whiteboard](/docs/api/rest/reference/Whiteboard/methods/#operation/DeleteAWhiteboardCollaborator)

### whiteboard_content:read

View and export whiteboard content

**Associated APIs:**

- [Download Whiteboards activity file](/docs/api/rest/reference/Whiteboard/methods/#operation/Downloadwhiteboardsactivityfile)
- [Get whiteboard export generation status](/docs/api/rest/reference/Whiteboard/methods/#operation/Getwhiteboardexportdatagenerationstatus)
- [List whiteboards sessions](/docs/api/rest/reference/Whiteboard/methods/#operation/Createwhiteboardsarchivefiles)
- [Download whiteboard export](/docs/api/rest/reference/Whiteboard/methods/#operation/Downloadwhiteboardexport)
- [List whiteboard sessions activities](/docs/api/rest/reference/Whiteboard/methods/#operation/Listwhiteboardsessionsarchivedfiles)

### whiteboard_content:read:admin

View and export the account's whiteboard content

**Associated APIs:**

- [List whiteboards sessions](/docs/api/rest/reference/Whiteboard/methods/#operation/Createwhiteboardsarchivefiles)
- [Download Whiteboards activity file](/docs/api/rest/reference/Whiteboard/methods/#operation/Downloadwhiteboardsactivityfile)
- [Download whiteboard export](/docs/api/rest/reference/Whiteboard/methods/#operation/Downloadwhiteboardexport)
- [List whiteboard sessions activities](/docs/api/rest/reference/Whiteboard/methods/#operation/Listwhiteboardsessionsarchivedfiles)
- [Get whiteboard export generation status](/docs/api/rest/reference/Whiteboard/methods/#operation/Getwhiteboardexportdatagenerationstatus)

### whiteboard_export:write

Create export data for your whiteboards

**Associated APIs:**

- [Create whiteboard export](/docs/api/rest/reference/Whiteboard/methods/#operation/Createwhiteboardsexport)

### whiteboard_export:write:admin

Create export data for the account's whiteboards

**Associated APIs:**

- [Create whiteboard export](/docs/api/rest/reference/Whiteboard/methods/#operation/Createwhiteboardsexport)
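
A full export spans two scope families: creating the export is listed under `whiteboard_export:write`, while checking its status and downloading it are listed under `whiteboard_content:read`. A minimal sketch that reports which scopes a token still lacks. `EXPORT_STEPS` and `missing_export_scopes` are hypothetical names.

```python
# Each entry pairs an operation ID with the user-level scope that lists it.
EXPORT_STEPS = [
    ("Createwhiteboardsexport", "whiteboard_export:write"),
    ("Getwhiteboardexportdatagenerationstatus", "whiteboard_content:read"),
    ("Downloadwhiteboardexport", "whiteboard_content:read"),
]


def missing_export_scopes(granted_scope, admin=False):
    """Hypothetical helper: return required scopes absent from the token."""
    # Both scopes have an account-level variant ending in ":admin".
    suffix = ":admin" if admin else ""
    required = {scope + suffix for _, scope in EXPORT_STEPS}
    return sorted(required - set(granted_scope.split()))


print(missing_export_scopes("whiteboard_export:write"))  # ['whiteboard_content:read']
```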

### whiteboard_file:read

View whiteboard file information

**Associated APIs:**

- [Download Imported Whiteboard File](/docs/api/rest/reference/Whiteboard/methods/#operation/Downloadembeddedwhiteboardfile)

### whiteboard_file:read:admin

View whiteboard file information

**Associated APIs:**

- [Download Imported Whiteboard File](/docs/api/rest/reference/Whiteboard/methods/#operation/Downloadembeddedwhiteboardfile)

### whiteboard_file:write

View and manage whiteboard file information

**Associated APIs:**

- [Upload file for whiteboard import](/docs/api/rest/reference/Whiteboard/methods/#operation/Uploadfileforwhiteboardimport)

### whiteboard_file:write:admin

View and manage the account's whiteboard file information

**Associated APIs:**

- [Upload file for whiteboard import](/docs/api/rest/reference/Whiteboard/methods/#operation/Uploadfileforwhiteboardimport)

### whiteboard_import:read

View the user's whiteboard import information

**Associated APIs:**

- [Get whiteboard import status](/docs/api/rest/reference/Whiteboard/methods/#operation/GetWhiteboardimportstatus)

### whiteboard_import:read:admin

View the account's whiteboard import information

**Associated APIs:**

- [Get whiteboard import status](/docs/api/rest/reference/Whiteboard/methods/#operation/GetWhiteboardimportstatus)

### whiteboard_import:write

View and manage the user's whiteboard import information

**Associated APIs:**

- [Create a new whiteboard by import](/docs/api/rest/reference/Whiteboard/methods/#operation/CreateWhiteboardImport)

### whiteboard_import:write:admin

View and manage the account's whiteboard import information

**Associated APIs:**

- [Create a new whiteboard by import](/docs/api/rest/reference/Whiteboard/methods/#operation/CreateWhiteboardImport)

### whiteboard_project:read

View the user's project information

**Associated APIs:**

- [Get a project](/docs/api/rest/reference/Whiteboard/methods/#operation/Getaproject)
- [List all projects](/docs/api/rest/reference/Whiteboard/methods/#operation/Listallprojects)

### whiteboard_project:read:admin

View the account's project information

**Associated APIs:**

- [List all projects](/docs/api/rest/reference/Whiteboard/methods/#operation/Listallprojects)
- [Get a project](/docs/api/rest/reference/Whiteboard/methods/#operation/Getaproject)

### whiteboard_project:write

View and manage the user's project information

**Associated APIs:**

- [Update project basic information](/docs/api/rest/reference/Whiteboard/methods/#operation/Updateproject)
- [Move whiteboards to a project](/docs/api/rest/reference/Whiteboard/methods/#operation/Movewhiteboardstoproject)
- [Create a new project](/docs/api/rest/reference/Whiteboard/methods/#operation/Createproject)
- [Remove whiteboards from a project](/docs/api/rest/reference/Whiteboard/methods/#operation/Removewhiteboardsfromaproject)
- [Delete a project](/docs/api/rest/reference/Whiteboard/methods/#operation/Deleteproject)

### whiteboard_project:write:admin

View and manage the account's project information

**Associated APIs:**

- [Update project basic information](/docs/api/rest/reference/Whiteboard/methods/#operation/Updateproject)
- [Remove whiteboards from a project](/docs/api/rest/reference/Whiteboard/methods/#operation/Removewhiteboardsfromaproject)
- [Delete a project](/docs/api/rest/reference/Whiteboard/methods/#operation/Deleteproject)
- [Create a new project](/docs/api/rest/reference/Whiteboard/methods/#operation/Createproject)
- [Move whiteboards to a project](/docs/api/rest/reference/Whiteboard/methods/#operation/Movewhiteboardstoproject)

### whiteboard_project_collaborator:read

View the user's project collaborator information

**Associated APIs:**

- [Get collaborators of a project](/docs/api/rest/reference/Whiteboard/methods/#operation/Getcollaboratorsofaproject)

### whiteboard_project_collaborator:read:admin

View the account's project collaborator information

**Associated APIs:**

- [Get collaborators of a project](/docs/api/rest/reference/Whiteboard/methods/#operation/Getcollaboratorsofaproject)

### whiteboard_project_collaborator:write

View and update the user's project collaborator information

**Associated APIs:**

- [Share a project to new users](/docs/api/rest/reference/Whiteboard/methods/#operation/Shareaprojecttonewusers)
- [Update project collaborators](/docs/api/rest/reference/Whiteboard/methods/#operation/Updateprojectcollaborators)
- [Remove the collaborator from a project](/docs/api/rest/reference/Whiteboard/methods/#operation/Removethecollaboratorfromaproject)

### whiteboard_project_collaborator:write:admin

View and update the account's project collaborator information

**Associated APIs:**

- [Share a project to new users](/docs/api/rest/reference/Whiteboard/methods/#operation/Shareaprojecttonewusers)
- [Remove the collaborator from a project](/docs/api/rest/reference/Whiteboard/methods/#operation/Removethecollaboratorfromaproject)
- [Update project collaborators](/docs/api/rest/reference/Whiteboard/methods/#operation/Updateprojectcollaborators)

### whiteboard_share_setting:write

View and manage your whiteboard sharing settings

**Associated APIs:**

- [Update whiteboard share setting](/docs/api/rest/reference/Whiteboard/methods/#operation/UpdateAWhiteboardShareSetting)

### whiteboard_share_setting:write:admin

View and manage the account's whiteboard sharing settings

**Associated APIs:**

- [Update whiteboard share setting](/docs/api/rest/reference/Whiteboard/methods/#operation/UpdateAWhiteboardShareSetting)

## Workspace

### workspace:read

View workspace reservation information

**Associated APIs:**

- [Get a workspace location floor map](/docs/api/rest/reference/zoom-rooms/methods/#operation/Getlocationfloormap)
- [Get a location's hot desk usage](/docs/api/rest/reference/zoom-rooms/methods/#operation/getHotDeskUsage)
- [Get a workspace reservation by reservationId](/docs/api/rest/reference/zoom-rooms/methods/#operation/GETGetaworkspacereservationbyreservationID)
- [List workspace additional information with time range](/docs/api/rest/reference/zoom-rooms/methods/#operation/Getaworkspaceadditionalenhancements)
- [Get a desk assignment](/docs/api/rest/reference/zoom-rooms/methods/#operation/Getadeskassignment)
- [Get a workspace's reservations](/docs/api/rest/reference/zoom-rooms/methods/#operation/listReservations)
- [List workspaces](/docs/api/rest/reference/zoom-rooms/methods/#operation/listWorkspaces)

### workspace:read:admin

View workspace reservation information for the account

**Associated APIs:**

- [Get a user's workspace's reservations](/docs/api/rest/reference/zoom-rooms/methods/#operation/userListReservations)
- [List workspaces](/docs/api/rest/reference/zoom-rooms/methods/#operation/listWorkspaces)
- [Get Workspace Calendar Free/Busy Event](/docs/api/rest/reference/zoom-rooms/methods/#operation/GetWorkspaceCalendarFree/BusyEvent)
- [Get a workspace](/docs/api/rest/reference/zoom-rooms/methods/#operation/getWorkspace)
- [Get a workspace QR code](/docs/api/rest/reference/zoom-rooms/methods/#operation/getWorkspaceQRCode)
- [Get a workspace asset](/docs/api/rest/reference/zoom-rooms/methods/#operation/get_workspace_asset)
- [Get a workspace reservation by reservationId](/docs/api/rest/reference/zoom-rooms/methods/#operation/GETGetaworkspacereservationbyreservationID)
- [Get a desk assignment](/docs/api/rest/reference/zoom-rooms/methods/#operation/Getadeskassignment)
- [List workspace additional information with time range](/docs/api/rest/reference/zoom-rooms/methods/#operation/Getaworkspaceadditionalenhancements)
- [List released workspaces by timeout](/docs/api/rest/reference/zoom-rooms/methods/#operation/getWorksapceReservationReleaseInof)
- [Get a workspace's reservations](/docs/api/rest/reference/zoom-rooms/methods/#operation/listReservations)
- [Get all workspace assets](/docs/api/rest/reference/zoom-rooms/methods/#operation/Getallworkspaceassets)
- [Get a location's hot desk usage](/docs/api/rest/reference/zoom-rooms/methods/#operation/getHotDeskUsage)
- [List workspace reservation questionnaires](/docs/api/rest/reference/zoom-rooms/methods/#operation/Listworkspacereservationquestionnaires)

### workspace:write

Edit workspace reservation information

**Associated APIs:**

- [Update workspace settings](/docs/api/rest/reference/zoom-rooms/methods/#operation/updateWorkspaceSettings)
- [Delete a reservation](/docs/api/rest/reference/zoom-rooms/methods/#operation/deleteReservation)
- [Update a reservation](/docs/api/rest/reference/zoom-rooms/methods/#operation/updateReservation)
- [Create a reservation](/docs/api/rest/reference/zoom-rooms/methods/#operation/createReservation)

### workspace:write:admin

Edit workspace reservation information for the account

**Associated APIs:**

- [Delete Workspace floor map](/docs/api/rest/reference/zoom-rooms/methods/#operation/DeleteWorkspaceFloorMap)
- [Update a workspace](/docs/api/rest/reference/zoom-rooms/methods/#operation/updateWorkspace)
- [Update a reservation](/docs/api/rest/reference/zoom-rooms/methods/#operation/updateReservation)
- [Create a workspace asset](/docs/api/rest/reference/zoom-rooms/methods/#operation/AddaWorkspaceasset)
- [Delete a workspace asset](/docs/api/rest/reference/zoom-rooms/methods/#operation/DeleteaWorkspaceasset)
- [Delete a reservation](/docs/api/rest/reference/zoom-rooms/methods/#operation/deleteReservation)
- [Set Workspace Calendar Free/Busy Event](/docs/api/rest/reference/zoom-rooms/methods/#operation/SetCalendarFree/BusyEvent)
- [Create a workspace](/docs/api/rest/reference/zoom-rooms/methods/#operation/createWorkspace)
- [Add or Update a Workspace floor map](/docs/api/rest/reference/zoom-rooms/methods/#operation/AddOrUpdateAWorkspaceFloorMap)
- [Edit a workspace asset](/docs/api/rest/reference/zoom-rooms/methods/#operation/PatchWorkspaceasset)
- [Delete a workspace](/docs/api/rest/reference/zoom-rooms/methods/#operation/deleteWorkspace)
- [Delete a desk assignment](/docs/api/rest/reference/zoom-rooms/methods/#operation/Deleteadeskassignment)
- [Create a reservation](/docs/api/rest/reference/zoom-rooms/methods/#operation/createReservation)
- [Check in/out of a reservation](/docs/api/rest/reference/zoom-rooms/methods/#operation/reservationEvent)
- [Update workspace settings](/docs/api/rest/reference/zoom-rooms/methods/#operation/updateWorkspaceSettings)
- [Set a desk assignment](/docs/api/rest/reference/zoom-rooms/methods/#operation/setADeskAssignment)

## Zoom AIC

### aic_archive:read:admin

View all users' AIC archive files

## Zoom Account

### data_request:read:admin

View and download data request information

**Associated APIs:**

- [Get download link for data access request file](/docs/api/rest/reference/account/methods/#operation/DownloadfilesfromDataRequest)
- [List data request history](/docs/api/rest/reference/account/methods/#operation/GetDataRequestsHistory)
- [List downloadable files for export data request](/docs/api/rest/reference/account/methods/#operation/GetDownloadableFilesforDataRequest)

### data_request:write:admin

Create and modify data requests

**Associated APIs:**

- [Create data (export/deletion) request](/docs/api/rest/reference/account/methods/#operation/CreateDataAccessRequest)
- [List downloadable files for export data request](/docs/api/rest/reference/account/methods/#operation/GetDownloadableFilesforDataRequest)
- [Get download link for data access request file](/docs/api/rest/reference/account/methods/#operation/DownloadfilesfromDataRequest)
- [List data request history](/docs/api/rest/reference/account/methods/#operation/GetDataRequestsHistory)
- [Cancel data deletion request](/docs/api/rest/reference/account/methods/#operation/CancelDataRequest)
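
`data_request:write:admin` lists all three APIs of `data_request:read:admin` plus create and cancel, so an app that only reads data requests can use the narrower scope. A minimal least-privilege sketch, assuming that "narrower" means "lists fewer operations". The operation IDs come from the links above; the constants and `narrowest_scope` are hypothetical.

```python
# Operation IDs copied from the link anchors above.
READ_OPS = {
    "DownloadfilesfromDataRequest",
    "GetDataRequestsHistory",
    "GetDownloadableFilesforDataRequest",
}
DATA_REQUEST_SCOPES = {
    "data_request:read:admin": READ_OPS,
    "data_request:write:admin": READ_OPS | {"CreateDataAccessRequest", "CancelDataRequest"},
}


def narrowest_scope(needed_ops):
    """Hypothetical helper: smallest single scope covering needed_ops, or None."""
    needed = set(needed_ops)
    # Keep only scopes that list every needed operation.
    covering = [s for s, ops in DATA_REQUEST_SCOPES.items() if needed <= ops]
    # Assumption: fewer listed operations means less privilege.
    return min(covering, key=lambda s: len(DATA_REQUEST_SCOPES[s]), default=None)


print(narrowest_scope(["GetDataRequestsHistory"]))  # data_request:read:admin
```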

## Zoom Auto Dialer

### dialer:read:admin

View Dialer

### dialer:write:admin

Manage Dialer

## Zoom Clips

### clips:read:master

View your sub accounts' clips info

**Associated APIs:**

- [List all clips](/docs/api/rest/reference/clips/ma/#operation/GetUserClips)

## Zoom Docs

### docs:read

Get basic info of a file

**Associated APIs:**

- [Get metadata of a file](/docs/api/rest/reference/Docs/methods/#operation/QueryFileMetadata)
- [List all children of a file](/docs/api/rest/reference/Docs/methods/#operation/ListAllChildren)

### docs:write

Edit basic info of a file

**Associated APIs:**

- [Create a new file](/docs/api/rest/reference/Docs/methods/#operation/CreateDoc)
- [Modify metadata of a file](/docs/api/rest/reference/Docs/methods/#operation/ModifyMetadata)

## Zoom Events

### zoom_events_access_links:read

View an event's access links

**Associated APIs:**

- [Get event access link](/docs/api/rest/reference/event/methods/#operation/GetEventAccessLink)
- [List event access links](/docs/api/rest/reference/event/methods/#operation/getEventAccessLinks)

### zoom_events_access_links:read:admin

View an event's access links

**Associated APIs:**

- [Get event access link](/docs/api/rest/reference/event/methods/#operation/GetEventAccessLink)
- [List event access links](/docs/api/rest/reference/event/methods/#operation/getEventAccessLinks)

### zoom_events_access_links:write

View and manage a Zoom event's access links

**Associated APIs:**

- [Create event access link](/docs/api/rest/reference/event/methods/#operation/createEventAccessLink)
- [Update event access](/docs/api/rest/reference/event/methods/#operation/updateEventAccess)
- [Delete event access link](/docs/api/rest/reference/event/methods/#operation/deleteEventAccessLink)

### zoom_events_access_links:write:admin

View and manage a Zoom event's access links

**Associated APIs:**

- [Create event access link](/docs/api/rest/reference/event/methods/#operation/createEventAccessLink)
- [Update event access](/docs/api/rest/reference/event/methods/#operation/updateEventAccess)
- [Delete event access link](/docs/api/rest/reference/event/methods/#operation/deleteEventAccessLink)

### zoom_events_attendee_actions:read

View attendee actions performed by the host for an event or session

**Associated APIs:**

- [List session attendee actions](/docs/api/rest/reference/event/methods/#operation/ListSessionAttendeeActions)
- [List event attendee actions](/docs/api/rest/reference/event/methods/#operation/ListEventAttendeeActions)

### zoom_events_attendee_actions:read:admin

View attendee actions performed by the host for an event or session

**Associated APIs:**

- [List event attendee actions](/docs/api/rest/reference/event/methods/#operation/ListEventAttendeeActions)
- [List session attendee actions](/docs/api/rest/reference/event/methods/#operation/ListSessionAttendeeActions)

### zoom_events_attendee_actions:write

View and manage attendee actions performed by the host for an event or session

**Associated APIs:**

- [Update event attendee actions](/docs/api/rest/reference/event/methods/#operation/UpdateEventAttendeeActions)
- [Update session attendee actions](/docs/api/rest/reference/event/methods/#operation/UpdateSessionAttendeeActions)

### zoom_events_attendee_actions:write:admin

View and manage attendee actions performed by the host for an event or session

**Associated APIs:**

- [Update session attendee actions](/docs/api/rest/reference/event/methods/#operation/UpdateSessionAttendeeActions)
- [Update event attendee actions](/docs/api/rest/reference/event/methods/#operation/UpdateEventAttendeeActions)

### zoom_events_basic:read

View your Zoom events

**Associated APIs:**

- [List events](/docs/api/rest/reference/event/methods/#operation/getEvents)
- [Get an event](/docs/api/rest/reference/event/methods/#operation/getEventInfo)

### zoom_events_basic:read:admin

View information for all events

**Associated APIs:**

- [Get an event](/docs/api/rest/reference/event/methods/#operation/getEventInfo)
- [List events](/docs/api/rest/reference/event/methods/#operation/getEvents)

### zoom_events_basic:write

Manage your Zoom events

**Associated APIs:**

- [Delete an event](/docs/api/rest/reference/event/methods/#operation/deleteEvent)
- [Event actions](/docs/api/rest/reference/event/methods/#operation/EventActions)
- [Update an event](/docs/api/rest/reference/event/methods/#operation/updateEvent)
- [Create an event](/docs/api/rest/reference/event/methods/#operation/createEvent)

### zoom_events_basic:write:admin

View and manage event information

**Associated APIs:**

- [Update an event](/docs/api/rest/reference/event/methods/#operation/updateEvent)
- [Create an event](/docs/api/rest/reference/event/methods/#operation/createEvent)
- [Event actions](/docs/api/rest/reference/event/methods/#operation/EventActions)
- [Delete an event](/docs/api/rest/reference/event/methods/#operation/deleteEvent)

### zoom_events_coeditor:write

View and manage coeditor information

**Associated APIs:**

- [Add or remove event co-editors](/docs/api/rest/reference/event/methods/#operation/coeditoractions)

### zoom_events_coeditor:write:admin

View and manage coeditor information

**Associated APIs:**

- [Add or remove event co-editors](/docs/api/rest/reference/event/methods/#operation/coeditoractions)

### zoom_events_coeditors:read

View Zoom event coeditor information

**Associated APIs:**

- [List coeditors](/docs/api/rest/reference/event/methods/#operation/getCoEditors)

### zoom_events_coeditors:read:admin

View Zoom event coeditor information

**Associated APIs:**

- [List coeditors](/docs/api/rest/reference/event/methods/#operation/getCoEditors)
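
The coeditor scopes are easy to mistype: the write scopes use the singular `zoom_events_coeditor`, while the read scopes use the plural `zoom_events_coeditors`. A minimal sketch that flags unknown names and suggests the closest listed one with the standard library's `difflib`; `KNOWN_SCOPES` and `unknown_scopes` are hypothetical, and only the four coeditor scopes are included.

```python
from difflib import get_close_matches

# Scope names copied from the headings above (coeditor scopes only).
KNOWN_SCOPES = [
    "zoom_events_coeditor:write",
    "zoom_events_coeditor:write:admin",
    "zoom_events_coeditors:read",
    "zoom_events_coeditors:read:admin",
]


def unknown_scopes(requested):
    """Hypothetical helper: map each unlisted scope to its closest match, or None."""
    problems = {}
    for scope in requested:
        if scope not in KNOWN_SCOPES:
            # n=1 keeps only the best fuzzy match, if any clears the default cutoff.
            matches = get_close_matches(scope, KNOWN_SCOPES, n=1)
            problems[scope] = matches[0] if matches else None
    return problems


print(unknown_scopes(["zoom_events_coeditors:write"]))
```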

### zoom_events_email:read

View emails for an event

**Associated APIs:**

- [List event email types](/docs/api/rest/reference/event/methods/#operation/listEmailTypes)
- [List event emails sent status](/docs/api/rest/reference/event/methods/#operation/listEmailSentStatuses)

### zoom_events_email:read:admin

View emails for an event

**Associated APIs:**

- [List event email types](/docs/api/rest/reference/event/methods/#operation/listEmailTypes)
- [List event emails sent status](/docs/api/rest/reference/event/methods/#operation/listEmailSentStatuses)

### zoom_events_exhibitors:read

View exhibitor information for an event

**Associated APIs:**

- [Get an exhibitor](/docs/api/rest/reference/event/methods/#operation/getExhibitorInfo)
- [List sponsor tiers](/docs/api/rest/reference/event/methods/#operation/ListSponsorTiers)
- [List exhibitors](/docs/api/rest/reference/event/methods/#operation/getExhibitors)

### zoom_events_exhibitors:read:admin

View exhibitor information for an event

**Associated APIs:**

- [Get an exhibitor](/docs/api/rest/reference/event/methods/#operation/getExhibitorInfo)
- [List sponsor tiers](/docs/api/rest/reference/event/methods/#operation/ListSponsorTiers)
- [List exhibitors](/docs/api/rest/reference/event/methods/#operation/getExhibitors)

### zoom_events_exhibitors:write

View and manage exhibitor information for an event

**Associated APIs:**

- [Create an exhibitor](/docs/api/rest/reference/event/methods/#operation/createExhibitor)
- [Delete an exhibitor](/docs/api/rest/reference/event/methods/#operation/deleteExhibitor)
- [Update exhibitor for an event](/docs/api/rest/reference/event/methods/#operation/updateExhibitor)

### zoom_events_exhibitors:write:admin

View and manage exhibitor information for an event

**Associated APIs:**

- [Create an exhibitor](/docs/api/rest/reference/event/methods/#operation/createExhibitor)
- [Update exhibitor for an event](/docs/api/rest/reference/event/methods/#operation/updateExhibitor)
- [Delete an exhibitor](/docs/api/rest/reference/event/methods/#operation/deleteExhibitor)

### zoom_events_file:write

Upload Zoom Events files

**Associated APIs:**

- [Upload events file](/docs/api/rest/reference/event/methods/#operation/uploadEventFile)
- [Upload events multipart files](/docs/api/rest/reference/event/methods/#operation/uploadMultipartEventFile)
- [Initiate and complete the multipart file upload](/docs/api/rest/reference/event/methods/#operation/initiateAndCompleteAEventMultipartUpload.)

### zoom_events_file:write:admin

Upload Zoom Events files at the account level

**Associated APIs:**

- [Upload events file](/docs/api/rest/reference/event/methods/#operation/uploadEventFile)
- [Upload events multipart files](/docs/api/rest/reference/event/methods/#operation/uploadMultipartEventFile)
- [Initiate and complete the multipart file upload](/docs/api/rest/reference/event/methods/#operation/initiateAndCompleteAEventMultipartUpload.)

### zoom_events_hub:write

Update Zoom Events hub configuration

**Associated APIs:**

- [Create a new hub host](/docs/api/rest/reference/event/methods/#operation/createHubHost)
- [Remove hub host](/docs/api/rest/reference/event/methods/#operation/deleteHubHost)

### zoom_events_hub:write:admin

Update Zoom Events hub information

**Associated APIs:**

- [Remove hub host](/docs/api/rest/reference/event/methods/#operation/deleteHubHost)
- [Create a new hub host](/docs/api/rest/reference/event/methods/#operation/createHubHost)

### zoom_events_hubs:read

View information for all hubs

**Associated APIs:**

- [List hubs](/docs/api/rest/reference/event/methods/#operation/getHubList)
- [List hub hosts](/docs/api/rest/reference/event/methods/#operation/gethubhostList)
- [List hub videos](/docs/api/rest/reference/event/methods/#operation/ListHubVideos)

### zoom_events_hubs:read:admin

View information for all hubs

**Associated APIs:**

- [List hubs](/docs/api/rest/reference/event/methods/#operation/getHubList)
- [List hub videos](/docs/api/rest/reference/event/methods/#operation/ListHubVideos)
- [List hub hosts](/docs/api/rest/reference/event/methods/#operation/gethubhostList)
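
The hub and coeditor scopes use a singular resource name for writes (`zoom_events_hub`, `zoom_events_coeditor`) and a plural one for reads (`zoom_events_hubs`, `zoom_events_coeditors`), which is easy to get wrong. A minimal sketch that catches such slips with fuzzy string matching follows; `suggest_scope` is a hypothetical helper and the 0.9 similarity cutoff is an assumption.

```python
import difflib
from typing import Optional

# Scope names copied from the hub and coeditor headings above.
KNOWN_SCOPES = [
    "zoom_events_coeditor:write",
    "zoom_events_coeditor:write:admin",
    "zoom_events_coeditors:read",
    "zoom_events_coeditors:read:admin",
    "zoom_events_hub:write",
    "zoom_events_hub:write:admin",
    "zoom_events_hubs:read",
    "zoom_events_hubs:read:admin",
]


def suggest_scope(name: str) -> Optional[str]:
    """Hypothetical helper: return the closest known scope, or None."""
    if name in KNOWN_SCOPES:
        return name
    # Assumption: a 0.9 cutoff accepts near misses and rejects unrelated names.
    matches = difflib.get_close_matches(name, KNOWN_SCOPES, n=1, cutoff=0.9)
    return matches[0] if matches else None


print(suggest_scope("zoom_events_hubs:write"))  # zoom_events_hub:write
print(suggest_scope("zoom_events_coeditor:read"))  # zoom_events_coeditors:read
```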

### zoom_events_registrants:read

View event registrant information

**Associated APIs:**

- [List session attendees](/docs/api/rest/reference/event/methods/#operation/getSessionAttendeeList)
- [List registrants](/docs/api/rest/reference/event/methods/#operation/getRegistrants)

### zoom_events_registrants:read:admin

View event registrant information

**Associated APIs:**

- [List registrants](/docs/api/rest/reference/event/methods/#operation/getRegistrants)
- [List session attendees](/docs/api/rest/reference/event/methods/#operation/getSessionAttendeeList)

### zoom_events_reports:read

View Zoom Events reports

**Associated APIs:**

- [Get session attendance report](/docs/api/rest/reference/event/methods/#operation/SessionAttendanceReport)
- [Get custom report](/docs/api/rest/reference/event/methods/#operation/getCustomEventReport)
- [Get chat transcripts report](/docs/api/rest/reference/event/methods/#operation/ChatTranscriptsReport)
- [Get event survey report](/docs/api/rest/reference/event/methods/#operation/EventSurveyReportApi)
- [Get event attendance (Live or Lobby) report](/docs/api/rest/reference/event/methods/#operation/EventAttendanceReport)
- [Get event registrations report](/docs/api/rest/reference/event/methods/#operation/EventRegistrationsReport)

### zoom_events_reports:read:admin

View Zoom Events reports

**Associated APIs:**

- [Get event registrations report](/docs/api/rest/reference/event/methods/#operation/EventRegistrationsReport)
- [Get chat transcripts report](/docs/api/rest/reference/event/methods/#operation/ChatTranscriptsReport)
- [Get event survey report](/docs/api/rest/reference/event/methods/#operation/EventSurveyReportApi)
- [Get custom report](/docs/api/rest/reference/event/methods/#operation/getCustomEventReport)
- [Get event attendance (Live or Lobby) report](/docs/api/rest/reference/event/methods/#operation/EventAttendanceReport)
- [Get session attendance report](/docs/api/rest/reference/event/methods/#operation/SessionAttendanceReport)

### zoom_events_sessions:read

View event session information

**Associated APIs:**

- [List session reservations](/docs/api/rest/reference/event/methods/#operation/ListSessionReservations)
- [Get ticket session join token by Event ID and Session ID](/docs/api/rest/reference/event/methods/#operation/getSessionJoinToken)
- [List session interpreters](/docs/api/rest/reference/event/methods/#operation/getSessionInterpreterList)
- [Get the session information](/docs/api/rest/reference/event/methods/#operation/getEventSessionInfo)
- [List sessions](/docs/api/rest/reference/event/methods/#operation/getEventSessionList)
- [List session polls](/docs/api/rest/reference/event/methods/#operation/getSessionPolls)
- [Get session livestream configuration](/docs/api/rest/reference/event/methods/#operation/getSessionLivestreamConfiguration)

### zoom_events_sessions:read:admin

View event session information

**Associated APIs:**

- [Get session livestream configuration](/docs/api/rest/reference/event/methods/#operation/getSessionLivestreamConfiguration)
- [Get ticket session join token by Event ID and Session ID](/docs/api/rest/reference/event/methods/#operation/getSessionJoinToken)
- [List session interpreters](/docs/api/rest/reference/event/methods/#operation/getSessionInterpreterList)
- [List session polls](/docs/api/rest/reference/event/methods/#operation/getSessionPolls)
- [Get the session information](/docs/api/rest/reference/event/methods/#operation/getEventSessionInfo)
- [List session reservations](/docs/api/rest/reference/event/methods/#operation/ListSessionReservations)
- [List sessions](/docs/api/rest/reference/event/methods/#operation/getEventSessionList)

### zoom_events_sessions:write

View and manage event session information

**Associated APIs:**

- [Create or update session polls](/docs/api/rest/reference/event/methods/#operation/updateSessionPolls)
- [Update a session](/docs/api/rest/reference/event/methods/#operation/updateEventSession)
- [Add session reservations](/docs/api/rest/reference/event/methods/#operation/AddSessionReservations)
- [Delete session reservations](/docs/api/rest/reference/event/methods/#operation/DeleteSessionReservations)
- [Update session livestream configuration](/docs/api/rest/reference/event/methods/#operation/UpdateSessionLivestreamConfiguration)
- [Delete a session](/docs/api/rest/reference/event/methods/#operation/deleteEventSession)
- [Create a session](/docs/api/rest/reference/event/methods/#operation/createEventSession)
- [Create or update session interpreters](/docs/api/rest/reference/event/methods/#operation/updateSessionInterpreters)

### zoom_events_sessions:write:admin

View and manage event session information

**Associated APIs:**

- [Create or update session polls](/docs/api/rest/reference/event/methods/#operation/updateSessionPolls)
- [Add session reservations](/docs/api/rest/reference/event/methods/#operation/AddSessionReservations)
- [Delete a session](/docs/api/rest/reference/event/methods/#operation/deleteEventSession)
- [Create a session](/docs/api/rest/reference/event/methods/#operation/createEventSession)
- [Update session livestream configuration](/docs/api/rest/reference/event/methods/#operation/UpdateSessionLivestreamConfiguration)
- [Delete session reservations](/docs/api/rest/reference/event/methods/#operation/DeleteSessionReservations)
- [Update a session](/docs/api/rest/reference/event/methods/#operation/updateEventSession)
- [Create or update session interpreters](/docs/api/rest/reference/event/methods/#operation/updateSessionInterpreters)
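
The session lists can also be read in reverse, from the operations an app calls to the scopes it should request. Here is a sketch under the assumption that the read and write lists above are complete and that the `:admin` variant covers the same operations; `required_scopes` is a hypothetical helper.

```python
# Operation IDs copied from the zoom_events_sessions links above.
READ_OPS = {
    "ListSessionReservations", "getSessionJoinToken",
    "getSessionInterpreterList", "getEventSessionInfo",
    "getEventSessionList", "getSessionPolls",
    "getSessionLivestreamConfiguration",
}
WRITE_OPS = {
    "updateSessionPolls", "updateEventSession", "AddSessionReservations",
    "DeleteSessionReservations", "UpdateSessionLivestreamConfiguration",
    "deleteEventSession", "createEventSession", "updateSessionInterpreters",
}


def required_scopes(operations: set, admin: bool = False) -> list:
    """Hypothetical helper: list the session scopes covering the operations."""
    unknown = operations - READ_OPS - WRITE_OPS
    if unknown:
        raise ValueError(f"not a session operation: {sorted(unknown)}")
    # Assumption: the :admin variant covers the same operation IDs.
    suffix = ":admin" if admin else ""
    scopes = []
    if operations & READ_OPS:
        scopes.append(f"zoom_events_sessions:read{suffix}")
    if operations & WRITE_OPS:
        scopes.append(f"zoom_events_sessions:write{suffix}")
    return scopes


print(required_scopes({"getSessionPolls", "updateSessionPolls"}))
# ['zoom_events_sessions:read', 'zoom_events_sessions:write']
```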

### zoom_events_speakers:read

View event speaker information

**Associated APIs:**

- [List speakers](/docs/api/rest/reference/event/methods/#operation/getSpeakers)
- [Get a speaker](/docs/api/rest/reference/event/methods/#operation/getSpeaker)

### zoom_events_speakers:read:admin

View event speaker information

**Associated APIs:**

- [List speakers](/docs/api/rest/reference/event/methods/#operation/getSpeakers)
- [Get a speaker](/docs/api/rest/reference/event/methods/#operation/getSpeaker)

### zoom_events_speakers:write

Manage event speaker information

**Associated APIs:**

- [Create a speaker](/docs/api/rest/reference/event/methods/#operation/createSpeaker)
- [Update a speaker](/docs/api/rest/reference/event/methods/#operation/updateSpeaker)
- [Delete a speaker](/docs/api/rest/reference/event/methods/#operation/deleteSpeaker)

### zoom_events_speakers:write:admin

Manage event speaker information

**Associated APIs:**

- [Create a speaker](/docs/api/rest/reference/event/methods/#operation/createSpeaker)
- [Delete a speaker](/docs/api/rest/reference/event/methods/#operation/deleteSpeaker)
- [Update a speaker](/docs/api/rest/reference/event/methods/#operation/updateSpeaker)

### zoom_events_ticket_types:read

View all event ticket types

**Associated APIs:**

- [List ticket types](/docs/api/rest/reference/event/methods/#operation/getEventTicketTypes)
- [List registration questions for ticket type](/docs/api/rest/reference/event/methods/#operation/getRegistrationQuestionsForTicketType)
- [List registration questions for an event](/docs/api/rest/reference/event/methods/#operation/getRegistrationQuestionsForEvent)

### zoom_events_ticket_types:read:admin

View all event ticket types

**Associated APIs:**

- [List ticket types](/docs/api/rest/reference/event/methods/#operation/getEventTicketTypes)
- [List registration questions for an event](/docs/api/rest/reference/event/methods/#operation/getRegistrationQuestionsForEvent)
- [List registration questions for ticket type](/docs/api/rest/reference/event/methods/#operation/getRegistrationQuestionsForTicketType)

### zoom_events_ticket_types:write

View and manage event ticket types

**Associated APIs:**

- [Create an event ticket type](/docs/api/rest/reference/event/methods/#operation/createTicketType)
- [Update registration questions for an event](/docs/api/rest/reference/event/methods/#operation/updateRegistrationQuestionsForEvent)
- [Update ticket type for an event](/docs/api/rest/reference/event/methods/#operation/updateTicketType)
- [Delete a ticket type](/docs/api/rest/reference/event/methods/#operation/deleteEventTicketType)
- [Update registration questions for ticket type](/docs/api/rest/reference/event/methods/#operation/updateRegistrationQuestionsForTicketType)

### zoom_events_ticket_types:write:admin

View and manage event ticket types

**Associated APIs:**

- [Update ticket type for an event](/docs/api/rest/reference/event/methods/#operation/updateTicketType)
- [Update registration questions for an event](/docs/api/rest/reference/event/methods/#operation/updateRegistrationQuestionsForEvent)
- [Create an event ticket type](/docs/api/rest/reference/event/methods/#operation/createTicketType)
- [Update registration questions for ticket type](/docs/api/rest/reference/event/methods/#operation/updateRegistrationQuestionsForTicketType)
- [Delete a ticket type](/docs/api/rest/reference/event/methods/#operation/deleteEventTicketType)

### zoom_events_tickets:read

View event tickets and event ticket details

**Associated APIs:**

- [Get a ticket](/docs/api/rest/reference/event/methods/#operation/getTicketDetails)
- [List tickets](/docs/api/rest/reference/event/methods/#operation/getTickets)

### zoom_events_tickets:read:admin

View event ticket information

**Associated APIs:**

- [Get a ticket](/docs/api/rest/reference/event/methods/#operation/getTicketDetails)
- [List tickets](/docs/api/rest/reference/event/methods/#operation/getTickets)

### zoom_events_tickets:write

Create event tickets

**Associated APIs:**

- [Create tickets](/docs/api/rest/reference/event/methods/#operation/createTickets)
- [Delete a ticket](/docs/api/rest/reference/event/methods/#operation/deleteTicket)
- [Update ticket](/docs/api/rest/reference/event/methods/#operation/Updateticket)

### zoom_events_tickets:write:admin

View and manage event ticket information

**Associated APIs:**

- [Delete a ticket](/docs/api/rest/reference/event/methods/#operation/deleteTicket)
- [Create tickets](/docs/api/rest/reference/event/methods/#operation/createTickets)
- [Update ticket](/docs/api/rest/reference/event/methods/#operation/Updateticket)
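
Scope names overlap as strings: `zoom_events_tickets:read` is a prefix of `zoom_events_tickets:read:admin`, and `zoom_events_ticket` is a prefix of both the ticket and ticket type scopes. This sketch compares whole tokens instead of substrings, assuming the granted scopes arrive as a space-delimited string as in RFC 6749. The sample value and `has_scope` are hypothetical.

```python
def has_scope(scope_field: str, wanted: str) -> bool:
    """Hypothetical helper: match a whole scope token, not a substring."""
    # Assumption: scopes are space-delimited, as in RFC 6749 section 3.3.
    return wanted in scope_field.split()


# Hypothetical sample value, not a real token response.
granted = "zoom_events_tickets:read:admin zoom_events_ticket_types:write"

print("zoom_events_tickets:read" in granted)  # True (substring match)
print(has_scope(granted, "zoom_events_tickets:read"))  # False
print(has_scope(granted, "zoom_events_tickets:read:admin"))  # True
```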

### zoom_events_vod_channels:read

View on-demand video channels

**Associated APIs:**

- [Get VOD channel details](/docs/api/rest/reference/event/methods/#operation/getVODChannelDetail)
- [List VOD channel videos](/docs/api/rest/reference/event/methods/#operation/ListVODChannelVideos)
- [List channels](/docs/api/rest/reference/event/methods/#operation/getVODChannels)

### zoom_events_vod_channels:read:admin

View on-demand video channels

**Associated APIs:**

- [List channels](/docs/api/rest/reference/event/methods/#operation/getVODChannels)
- [List VOD channel videos](/docs/api/rest/reference/event/methods/#operation/ListVODChannelVideos)
- [Get VOD channel details](/docs/api/rest/reference/event/methods/#operation/getVODChannelDetail)

### zoom_events_vod_channels:write

View and manage on-demand video channels

**Associated APIs:**

- [Add VOD channel videos](/docs/api/rest/reference/event/methods/#operation/AddVODChannelVideos)
- [Create VOD channel](/docs/api/rest/reference/event/methods/#operation/createVodChannel)
- [Delete VOD channel video](/docs/api/rest/reference/event/methods/#operation/DeleteVODChannelVideo)
- [VOD channel actions](/docs/api/rest/reference/event/methods/#operation/vodChannelActions)
- [Update VOD channel](/docs/api/rest/reference/event/methods/#operation/UpdateVideoChannel)
- [Delete VOD channel](/docs/api/rest/reference/event/methods/#operation/DeleteVODChannel)

### zoom_events_vod_channels:write:admin

View and manage on-demand video channels

**Associated APIs:**

- [Update VOD channel](/docs/api/rest/reference/event/methods/#operation/UpdateVideoChannel)
- [Add VOD channel videos](/docs/api/rest/reference/event/methods/#operation/AddVODChannelVideos)
- [Create VOD channel](/docs/api/rest/reference/event/methods/#operation/createVodChannel)
- [Delete VOD channel video](/docs/api/rest/reference/event/methods/#operation/DeleteVODChannelVideo)
- [VOD channel actions](/docs/api/rest/reference/event/methods/#operation/vodChannelActions)
- [Delete VOD channel](/docs/api/rest/reference/event/methods/#operation/DeleteVODChannel)

### zoom_events_vod_registration:read

Read VOD channel registrations

**Associated APIs:**

- [List VOD registrations](/docs/api/rest/reference/event/methods/#operation/ListVODRegistration)
- [Get VOD registration questions](/docs/api/rest/reference/event/methods/#operation/getRegistrationQuestionsForVODChannel)

### zoom_events_vod_registration:read:admin

Read VOD channel registration settings

**Associated APIs:**

- [List VOD registrations](/docs/api/rest/reference/event/methods/#operation/ListVODRegistration)
- [Get VOD registration questions](/docs/api/rest/reference/event/methods/#operation/getRegistrationQuestionsForVODChannel)

### zoom_events_vod_registration:write

Update VOD channel registrations

**Associated APIs:**

- [Update VOD channel registration questions](/docs/api/rest/reference/event/methods/#operation/updateRegistrationQuestionsForVODchannel)
- [VOD channel registration](/docs/api/rest/reference/event/methods/#operation/VODTicketRegistration)

### zoom_events_vod_registration:write:admin

Update VOD channel registrations

**Associated APIs:**

- [Update VOD channel registration questions](/docs/api/rest/reference/event/methods/#operation/updateRegistrationQuestionsForVODchannel)
- [VOD channel registration](/docs/api/rest/reference/event/methods/#operation/VODTicketRegistration)

### zoom_events_vod_reports:read

View Zoom Events VOD reports

**Associated APIs:**

- [Get VOD channel registration report](/docs/api/rest/reference/event/methods/#operation/VodChannelReigistration)

### zoom_events_vod_reports:read:admin

View Zoom Events VOD reports

**Associated APIs:**

- [Get VOD channel registration report](/docs/api/rest/reference/event/methods/#operation/VodChannelReigistration)

## Zoom IQ

### iq_account:read:admin

View all account settings information

**Associated APIs:**

- [Get indicators settings [Deprecated]](/docs/api/rest/reference/iq/methods/#operation/accountSettingsIndicatorsDeprecated)
- [Get indicators settings](/docs/api/rest/reference/iq/methods/#operation/accountIndicatorsSettings)

### iq_coaching:read

View your coaching information

**Associated APIs:**

- [Get conversation scorecards](/docs/api/rest/reference/iq/methods/#operation/getConversationScorecardsById)
- [Get conversation scorecards [Deprecated]](/docs/api/rest/reference/iq/methods/#operation/getConversationScorecardsDeprecated)

### iq_coaching:read:admin

View all coaching information

**Associated APIs:**

- [Get conversation scorecards](/docs/api/rest/reference/iq/methods/#operation/getConversationScorecardsById)
- [Get conversation scorecards [Deprecated]](/docs/api/rest/reference/iq/methods/#operation/getConversationScorecardsDeprecated)

### iq_comment:read

View your comment information

**Associated APIs:**

- [Get conversation comments](/docs/api/rest/reference/iq/methods/#operation/getConversationCommentsById)
- [Get conversation comments [Deprecated]](/docs/api/rest/reference/iq/methods/#operation/getConversationCommentsDeprecated)

### iq_comment:read:admin

Manage all comments information

**Associated APIs:**

- [Get conversation comments](/docs/api/rest/reference/iq/methods/#operation/getConversationCommentsById)
- [Get conversation comments [Deprecated]](/docs/api/rest/reference/iq/methods/#operation/getConversationCommentsDeprecated)

### iq_comment:write

Manage your comment information

**Associated APIs:**

- [Get conversation comments [Deprecated]](/docs/api/rest/reference/iq/methods/#operation/getConversationCommentsDeprecated)
- [Get conversation comments](/docs/api/rest/reference/iq/methods/#operation/getConversationCommentsById)
- [Add new comments to the conversation](/docs/api/rest/reference/iq/methods/#operation/addConversationComments)
- [Add new comments to the conversation [Deprecated]](/docs/api/rest/reference/iq/methods/#operation/addConversationCommentDeprecated)
- [Delete conversation's comment](/docs/api/rest/reference/iq/methods/#operation/deleteConversationCommentById)
- [Edit conversation comment](/docs/api/rest/reference/iq/methods/#operation/editConversationCommentById)
- [Delete conversation's comment [Deprecated]](/docs/api/rest/reference/iq/methods/#operation/deleteConversationCommentDeprecated)
- [Edit conversation comment [Deprecated]](/docs/api/rest/reference/iq/methods/#operation/editConversationCommentDeprecated)

### iq_comment:write:admin

Manage all comment information

**Associated APIs:**

- [Add new comments to the conversation [Deprecated]](/docs/api/rest/reference/iq/methods/#operation/addConversationCommentDeprecated)
- [Edit conversation comment](/docs/api/rest/reference/iq/methods/#operation/editConversationCommentById)
- [Delete conversation's comment [Deprecated]](/docs/api/rest/reference/iq/methods/#operation/deleteConversationCommentDeprecated)
- [Delete conversation's comment](/docs/api/rest/reference/iq/methods/#operation/deleteConversationCommentById)
- [Edit conversation comment [Deprecated]](/docs/api/rest/reference/iq/methods/#operation/editConversationCommentDeprecated)
- [Add new comments to the conversation](/docs/api/rest/reference/iq/methods/#operation/addConversationComments)
- [Get conversation comments [Deprecated]](/docs/api/rest/reference/iq/methods/#operation/getConversationCommentsDeprecated)
- [Get conversation comments](/docs/api/rest/reference/iq/methods/#operation/getConversationCommentsById)
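
The `iq_comment` write scopes also list the read operation, so requesting both read and write at the same level looks redundant. A minimal sketch that drops a scope whose operations are a strict subset of another's is shown here. It assumes the lists above are complete, omits deprecated operations, and never lets a user-level scope replace an admin one. `prune_scopes` is a hypothetical helper.

```python
# Non-deprecated operation IDs copied from the iq_comment links above.
READ_OPS = {"getConversationCommentsById"}
WRITE_OPS = READ_OPS | {
    "addConversationComments",
    "editConversationCommentById",
    "deleteConversationCommentById",
}
SCOPE_OPS = {
    "iq_comment:read": READ_OPS,
    "iq_comment:read:admin": READ_OPS,
    "iq_comment:write": WRITE_OPS,
    "iq_comment:write:admin": WRITE_OPS,
}


def prune_scopes(requested: set) -> list:
    """Hypothetical helper: drop scopes covered by a broader one at the same level."""
    def covered(scope: str) -> bool:
        # Assumption: admin and user-level scopes are not interchangeable.
        return any(
            other.endswith(":admin") == scope.endswith(":admin")
            and SCOPE_OPS[scope] < SCOPE_OPS[other]
            for other in requested
        )

    return sorted(scope for scope in requested if not covered(scope))


print(prune_scopes({"iq_comment:read", "iq_comment:write"}))
# ['iq_comment:write']
```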

### iq_conversation:read

View your conversation information

**Associated APIs:**

- [Get conversation content analysis](/docs/api/rest/reference/iq/methods/#operation/getConversationContentAnalysisById)
- [Get conversation content analysis [Deprecated]](/docs/api/rest/reference/iq/methods/#operation/getConversationContentAnalysisDeprecated)
- [Get conversation interactions [Deprecated]](/docs/api/rest/reference/iq/methods/#operation/getConversationInteractionsDeprecated)
- [List conversations](/docs/api/rest/reference/iq/methods/#operation/listAllConversations)
- [Get conversation information [Deprecated]](/docs/api/rest/reference/iq/methods/#operation/getConversationInfoDeprecated)
- [Get conversation interactions](/docs/api/rest/reference/iq/methods/#operation/getConversationInteraction)
- [List scheduled meetings](/docs/api/rest/reference/iq/methods/#operation/Listallscheduledmeetings)
- [Get conversation information](/docs/api/rest/reference/iq/methods/#operation/getConversationDetail)
- [List conversations [Deprecated]](/docs/api/rest/reference/iq/methods/#operation/listConversationsDeprecated)

### iq_conversation:read:admin

View all conversation information

**Associated APIs:**

- [Get conversation content analysis](/docs/api/rest/reference/iq/methods/#operation/getConversationContentAnalysisById)
- [List conversations](/docs/api/rest/reference/iq/methods/#operation/listAllConversations)
- [Get conversation interactions [Deprecated]](/docs/api/rest/reference/iq/methods/#operation/getConversationInteractionsDeprecated)
- [Get conversation content analysis [Deprecated]](/docs/api/rest/reference/iq/methods/#operation/getConversationContentAnalysisDeprecated)
- [Get conversation information [Deprecated]](/docs/api/rest/reference/iq/methods/#operation/getConversationInfoDeprecated)
- [List conversations [Deprecated]](/docs/api/rest/reference/iq/methods/#operation/listConversationsDeprecated)
- [Get conversation interactions](/docs/api/rest/reference/iq/methods/#operation/getConversationInteraction)
- [List scheduled meetings](/docs/api/rest/reference/iq/methods/#operation/Listallscheduledmeetings)
- [Get conversation information](/docs/api/rest/reference/iq/methods/#operation/getConversationDetail)

### iq_conversation:write

Manage your conversation information

**Associated APIs:**

- [Update conversation host id to new host id by conversation id [Deprecated]](/docs/api/rest/reference/iq/methods/#operation/UpdateconversationhostidtonewhostidbyconversationidDeprecated)
- [Get conversation information [Deprecated]](/docs/api/rest/reference/iq/methods/#operation/getConversationInfoDeprecated)
- [Get conversation interactions [Deprecated]](/docs/api/rest/reference/iq/methods/#operation/getConversationInteractionsDeprecated)
- [Delete conversation by conversation ID [Deprecated]](/docs/api/rest/reference/iq/methods/#operation/deleteConversationDeprecated)
- [Add conversation by file ID or download URL](/docs/api/rest/reference/iq/methods/#operation/AddConversationByFileIdOrDownloadUrl)
- [Add conversation by meeting record URL or meeting UUID](/docs/api/rest/reference/iq/methods/#operation/addConversationByRecord)
- [Upload IQ file [Deprecated]](/docs/api/rest/reference/iq/methods/#operation/UploadIQFileDeprecated)
- [Get conversation interactions](/docs/api/rest/reference/iq/methods/#operation/getConversationInteraction)
- [List scheduled meetings](/docs/api/rest/reference/iq/methods/#operation/Listallscheduledmeetings)
- [Initiate and complete a multipart upload](/docs/api/rest/reference/iq/methods/#operation/InitiateAndCompleteAMultipartUpload)
- [Get conversation information](/docs/api/rest/reference/iq/methods/#operation/getConversationDetail)
- [Add conversation by file ID or download URL [Deprecated]](/docs/api/rest/reference/iq/methods/#operation/AddConversationByFileIdOrDownloadUrlDeprecated)
- [Add conversation by meeting record URL or meeting UUID [Deprecated]](/docs/api/rest/reference/iq/methods/#operation/addConversationDeprecated)
- [Upload IQ multipart file](/docs/api/rest/reference/iq/methods/#operation/UploadZraMultipartFile.)
- [Get conversation content analysis [Deprecated]](/docs/api/rest/reference/iq/methods/#operation/getConversationContentAnalysisDeprecated)
- [Upload IQ file](/docs/api/rest/reference/iq/methods/#operation/UploadZraFile)
- [Update conversation host id to new host id by conversation id](/docs/api/rest/reference/iq/methods/#operation/UpdateConversationhostid2NewHostidByConversationId)
- [Delete conversation by conversation ID](/docs/api/rest/reference/iq/methods/#operation/deleteConversationById)
- [Get conversation content analysis](/docs/api/rest/reference/iq/methods/#operation/getConversationContentAnalysisById)
- [List conversations](/docs/api/rest/reference/iq/methods/#operation/listAllConversations)
- [List conversations [Deprecated]](/docs/api/rest/reference/iq/methods/#operation/listConversationsDeprecated)
- [Upload IQ multipart file [Deprecated]](/docs/api/rest/reference/iq/methods/#operation/UploadIqMultipartFileDeprecated)

### iq_conversation:write:admin

Manage all conversation information

**Associated APIs:**

- [Get conversation interactions](/docs/api/rest/reference/iq/methods/#operation/getConversationInteraction)
- [List conversations [Deprecated]](/docs/api/rest/reference/iq/methods/#operation/listConversationsDeprecated)
- [Upload IQ multipart file [Deprecated]](/docs/api/rest/reference/iq/methods/#operation/UploadIqMultipartFileDeprecated)
- [Delete conversation by conversation ID [Deprecated]](/docs/api/rest/reference/iq/methods/#operation/deleteConversationDeprecated)
- [Update conversation host id to new host id by conversation id [Deprecated]](/docs/api/rest/reference/iq/methods/#operation/UpdateconversationhostidtonewhostidbyconversationidDeprecated)
- [List conversations](/docs/api/rest/reference/iq/methods/#operation/listAllConversations)
- [Upload IQ file [Deprecated]](/docs/api/rest/reference/iq/methods/#operation/UploadIQFileDeprecated)
- [Get conversation interactions [Deprecated]](/docs/api/rest/reference/iq/methods/#operation/getConversationInteractionsDeprecated)
- [Upload IQ multipart file](/docs/api/rest/reference/iq/methods/#operation/UploadZraMultipartFile.)
- [Add conversation by meeting record URL or meeting UUID [Deprecated]](/docs/api/rest/reference/iq/methods/#operation/addConversationDeprecated)
- [List scheduled meetings](/docs/api/rest/reference/iq/methods/#operation/Listallscheduledmeetings)
- [Get conversation information](/docs/api/rest/reference/iq/methods/#operation/getConversationDetail)
- [Add conversation by meeting record url or meeting UUID.](/docs/api/rest/reference/iq/methods/#operation/addConversationByRecord)
- [Update conversation host id to new host id by conversation id](/docs/api/rest/reference/iq/methods/#operation/UpdateConversationhostid2NewHostidByConversationId)
- [Get conversation content analysis](/docs/api/rest/reference/iq/methods/#operation/getConversationContentAnalysisById)
- [Add conversation by file ID or download URL [Deprecated]](/docs/api/rest/reference/iq/methods/#operation/AddConversationByFileIdOrDownloadUrlDeprecated)
- [Get conversation content analysis [Deprecated]](/docs/api/rest/reference/iq/methods/#operation/getConversationContentAnalysisDeprecated)
- [Upload IQ file](/docs/api/rest/reference/iq/methods/#operation/UploadZraFile)
- [Initiate and complete a multipart upload](/docs/api/rest/reference/iq/methods/#operation/InitiateAndCompleteAMultipartUpload)
- [Get conversation information [Deprecated]](/docs/api/rest/reference/iq/methods/#operation/getConversationInfoDeprecated)
- [Add conversation by file ID or download URL](/docs/api/rest/reference/iq/methods/#operation/AddConversationByFileIdOrDownloadUrl)
- [Delete conversation by conversation ID](/docs/api/rest/reference/iq/methods/#operation/deleteConversationById)
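
The conversation lists mix current and deprecated operations. One way to separate them is to parse each list item and keep the entries whose label lacks the `[Deprecated]` marker. The sketch assumes every item follows the link format used on this page; `current_operations` is a hypothetical helper.

```python
import re

# Assumption: each item looks like "- [label](path#operation/ID)".
# The greedy label group also captures a nested "[Deprecated]" marker.
ITEM = re.compile(r"^- \[(?P<label>.+)\]\([^)]*#operation/(?P<op>[^)]+)\)$")


def current_operations(markdown: str) -> list:
    """Hypothetical helper: return IDs of operations not marked deprecated."""
    ops = []
    for line in markdown.splitlines():
        match = ITEM.match(line.strip())
        if match and not match["label"].endswith("[Deprecated]"):
            ops.append(match["op"])
    return ops


sample = """
- [Upload IQ file [Deprecated]](/docs/api/rest/reference/iq/methods/#operation/UploadIQFileDeprecated)
- [Upload IQ file](/docs/api/rest/reference/iq/methods/#operation/UploadZraFile)
- [List conversations](/docs/api/rest/reference/iq/methods/#operation/listAllConversations)
"""
print(current_operations(sample))  # ['UploadZraFile', 'listAllConversations']
```

A current operation ID is not always the deprecated ID minus its suffix (`UploadIQFileDeprecated` pairs with `UploadZraFile`), so match replacements by label rather than by ID.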

### iq_deal:read

Retrieve Zoom IQ deal information and activities

**Associated APIs:**

- [List deals [Deprecated]](/docs/api/rest/reference/iq/methods/#operation/listDealsDeprecated)
- [Get deal information](/docs/api/rest/reference/iq/methods/#operation/getDealDetail)
- [List deals](/docs/api/rest/reference/iq/methods/#operation/listAllDeals)
- [Get deal activities](/docs/api/rest/reference/iq/methods/#operation/geAllActivitiesFromDeal)
- [Get deal information [Deprecated]](/docs/api/rest/reference/iq/methods/#operation/getDealInfoDeprecated)
- [Get deal activities [Deprecated]](/docs/api/rest/reference/iq/methods/#operation/getDealActivitiesDeprecated)

### iq_deal:read:admin

Retrieve Zoom IQ deal information and activities

**Associated APIs:**

- [Get deal information](/docs/api/rest/reference/iq/methods/#operation/getDealDetail)
- [List deals [Deprecated]](/docs/api/rest/reference/iq/methods/#operation/listDealsDeprecated)
- [Get deal information [Deprecated]](/docs/api/rest/reference/iq/methods/#operation/getDealInfoDeprecated)
- [Get deal activities [Deprecated]](/docs/api/rest/reference/iq/methods/#operation/getDealActivitiesDeprecated)
- [Get deal activities](/docs/api/rest/reference/iq/methods/#operation/geAllActivitiesFromDeal)
- [List deals](/docs/api/rest/reference/iq/methods/#operation/listAllDeals)

### iq_deal:write

View and manage deal activities

**Associated APIs:**

- [List deals [Deprecated]](/docs/api/rest/reference/iq/methods/#operation/listDealsDeprecated)
- [Get deal information](/docs/api/rest/reference/iq/methods/#operation/getDealDetail)
- [Get deal activities [Deprecated]](/docs/api/rest/reference/iq/methods/#operation/getDealActivitiesDeprecated)
- [Delete activity from the deal](/docs/api/rest/reference/iq/methods/#operation/DeleteActivityFromDeal)
- [Get deal information [Deprecated]](/docs/api/rest/reference/iq/methods/#operation/getDealInfoDeprecated)
- [Get deal activities](/docs/api/rest/reference/iq/methods/#operation/geAllActivitiesFromDeal)
- [Delete activity from the deal [Deprecated]](/docs/api/rest/reference/iq/methods/#operation/DeleteActivityFromTheDealDeprecated)
- [List deals](/docs/api/rest/reference/iq/methods/#operation/listAllDeals)

### iq_deal:write:admin

View and manage deal activities

**Associated APIs:**

- [Delete activity from the deal [Deprecated]](/docs/api/rest/reference/iq/methods/#operation/DeleteActivityFromTheDealDeprecated)
- [Get deal activities [Deprecated]](/docs/api/rest/reference/iq/methods/#operation/getDealActivitiesDeprecated)
- [Delete activity from the deal](/docs/api/rest/reference/iq/methods/#operation/DeleteActivityFromDeal)
- [List deals [Deprecated]](/docs/api/rest/reference/iq/methods/#operation/listDealsDeprecated)
- [Get deal information [Deprecated]](/docs/api/rest/reference/iq/methods/#operation/getDealInfoDeprecated)
- [Get deal information](/docs/api/rest/reference/iq/methods/#operation/getDealDetail)
- [List deals](/docs/api/rest/reference/iq/methods/#operation/listAllDeals)
- [Get deal activities](/docs/api/rest/reference/iq/methods/#operation/geAllActivitiesFromDeal)
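
The `iq_deal` write scopes list the same read operations as `iq_deal:read:admin` and add the delete operation. A minimal sketch of a pre-flight check against these lists, assuming the granted scopes arrive as one space-delimited string (the OAuth 2.0 convention). `DEAL_READS`, `SCOPE_OPERATIONS`, and `can_call` are hypothetical names; the operation IDs are copied from the link anchors, and deprecated operations are left out.

```python
# Hypothetical lookup table; operation IDs are copied from the link anchors.
DEAL_READS = {"getDealDetail", "listAllDeals", "geAllActivitiesFromDeal"}

SCOPE_OPERATIONS = {
    "iq_deal:read:admin": DEAL_READS,
    "iq_deal:write": DEAL_READS | {"DeleteActivityFromDeal"},
    "iq_deal:write:admin": DEAL_READS | {"DeleteActivityFromDeal"},
}


def can_call(granted: str, operation: str) -> bool:
    """Hypothetical helper: True if any granted scope lists the operation."""
    # Assumption: `granted` is a space-delimited scope string.
    # Scopes missing from the table contribute no operations.
    return any(
        operation in SCOPE_OPERATIONS.get(scope, set())
        for scope in granted.split()
    )


print(can_call("iq_deal:read:admin", "DeleteActivityFromDeal"))  # False
print(can_call("iq_deal:write", "listAllDeals"))  # True
```

A local check like this only fails fast on a missing scope; the API still makes the final authorization decision.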

### iq_playlist:read

View information for all playlists

**Associated APIs:**

- [Get a user's playlist [Deprecated]](/docs/api/rest/reference/iq/methods/#operation/getUserPlaylistDeprecated)
- [Get a user's playlist](/docs/api/rest/reference/iq/methods/#operation/getUserPlaylists)

### iq_playlist:read:admin

View information for all playlists

**Associated APIs:**

- [Get a user's playlist [Deprecated]](/docs/api/rest/reference/iq/methods/#operation/getUserPlaylistDeprecated)
- [Get a user's playlist](/docs/api/rest/reference/iq/methods/#operation/getUserPlaylists)

### iq_team:read

Get team info at the user level

**Associated APIs:**

- [List Account Teams](/docs/api/rest/reference/iq/methods/#operation/ListTeams)
- [List Account Teams [Deprecated]](/docs/api/rest/reference/iq/methods/#operation/ListAccountTeamsDeprecated)

### iq_team:read:admin

Get team info

**Associated APIs:**

- [List Account Teams [Deprecated]](/docs/api/rest/reference/iq/methods/#operation/ListAccountTeamsDeprecated)
- [List Unassigned Team Users](/docs/api/rest/reference/iq/methods/#operation/ListUnassignedTeamUsers)
- [Get Team Detail](/docs/api/rest/reference/iq/methods/#operation/GetTeamDetail)
- [List Team Managers](/docs/api/rest/reference/iq/methods/#operation/ListTeamManagers)
- [List Account Teams](/docs/api/rest/reference/iq/methods/#operation/ListTeams)
- [List Team Members](/docs/api/rest/reference/iq/methods/#operation/ListTeamMembers)

### iq_team:write:admin

View and edit team resources

**Associated APIs:**

- [Remove additional access from current team](/docs/api/rest/reference/iq/methods/#operation/DeleteSharedFromTeams)
- [Assign Team Members](/docs/api/rest/reference/iq/methods/#operation/AssignTeamMembers)
- [Move team to new parent](/docs/api/rest/reference/iq/methods/#operation/MoveTeam)
- [Assign Team Managers](/docs/api/rest/reference/iq/methods/#operation/AssignTeamManagers)
- [Unassign Team Managers](/docs/api/rest/reference/iq/methods/#operation/UnassignTeamManagers)
- [Create Team](/docs/api/rest/reference/iq/methods/#operation/CreateTeam)
- [Delete Team](/docs/api/rest/reference/iq/methods/#operation/DeleteTeam)
- [Update Team name](/docs/api/rest/reference/iq/methods/#operation/UpdateTeam)
- [Remove additional access from target teams](/docs/api/rest/reference/iq/methods/#operation/DeleteSharedToTeams)
- [Grant additional access to current team](/docs/api/rest/reference/iq/methods/#operation/AddSharedFromTeams)
- [Unassign Team Members](/docs/api/rest/reference/iq/methods/#operation/UnassignTeamMembers)
- [Grant additional access to target teams](/docs/api/rest/reference/iq/methods/#operation/AddSharedToTeams)
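
The list for `iq_team:write:admin` names only operations that change teams, while `ListTeamMembers` is listed under `iq_team:read:admin`. A minimal sketch that finds the fewest scopes whose lists cover a set of operations by brute-force search. `TEAM_SCOPES` and `smallest_scope_set` are hypothetical names, and only a subset of the write operations is included.

```python
from itertools import combinations

# Hypothetical table, ordered narrowest first so ties favor narrower scopes.
TEAM_SCOPES = {
    "iq_team:read": {"ListTeams"},
    "iq_team:read:admin": {
        "ListTeams", "GetTeamDetail", "ListTeamManagers",
        "ListTeamMembers", "ListUnassignedTeamUsers",
    },
    "iq_team:write:admin": {
        "CreateTeam", "UpdateTeam", "DeleteTeam", "MoveTeam",
        "AssignTeamMembers", "UnassignTeamMembers",
    },
}


def smallest_scope_set(needed: set) -> list:
    """Hypothetical helper: fewest scopes whose operations cover `needed`."""
    # Try every 1-scope combination, then every 2-scope one, and so on.
    for size in range(1, len(TEAM_SCOPES) + 1):
        for combo in combinations(TEAM_SCOPES, size):
            covered = set().union(*(TEAM_SCOPES[scope] for scope in combo))
            if needed <= covered:
                return list(combo)
    raise ValueError(f"no scope combination covers {sorted(needed)}")


print(smallest_scope_set({"ListTeams"}))  # ['iq_team:read']
print(smallest_scope_set({"ListTeamMembers", "AssignTeamMembers"}))
# ['iq_team:read:admin', 'iq_team:write:admin']
```

Brute force is exponential in the number of scopes, which is acceptable for a single scope family of this size.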

## Zoom Meeting

### meeting_summary:write

View and manage your meeting summaries

**Associated APIs:**

- [Delete a meeting or webinar summary](/docs/api/rest/reference/zoom-api/methods/#operation/Deletemeetingorwebinarsummary)

### meeting_summary:write:admin

View and manage all user meeting summaries

**Associated APIs:**

- [Delete a meeting or webinar summary](/docs/api/rest/reference/zoom-api/methods/#operation/Deletemeetingorwebinarsummary)

## Zoom Quality Management

### qm_interactions:write

Manage interactions

### qm_interactions:write:admin

Manage interactions

## Zoom User

### division:read:admin

View divisions

**Associated APIs:**

- [List divisions](/docs/api/rest/reference/user/methods/#operation/listDivisions)
- [Get a division](/docs/api/rest/reference/user/methods/#operation/Getdivision)
- [List division members](/docs/api/rest/reference/user/methods/#operation/listDivisionMembers)

### division:wirte:admin

View and manage divisions

**Associated APIs:**

- [Create a division](/docs/api/rest/reference/user/methods/#operation/Createadivision)
- [Update a division](/docs/api/rest/reference/user/methods/#operation/Updateadivision)
- [Get a division](/docs/api/rest/reference/user/methods/#operation/Getdivision)
- [Assign a division](/docs/api/rest/reference/user/methods/#operation/assigndivisionMember)
- [Delete a division](/docs/api/rest/reference/user/methods/#operation/Deletedivision)

## Zoom Video Management

### video_mgmt_channels:read

View video channel information

**Associated APIs:**

- [List channels](/docs/api/rest/reference/https:/developers.zoom.us/docs/api/methods/#operation/listVideoChannels)
- [List channel permissions](/docs/api/rest/reference/https:/developers.zoom.us/docs/api/methods/#operation/listChannelPermissions)
- [List channel videos](/docs/api/rest/reference/https:/developers.zoom.us/docs/api/methods/#operation/ListChannelVideos)
- [List channel playlists](/docs/api/rest/reference/https:/developers.zoom.us/docs/api/methods/#operation/ListChannelPlaylists)
- [Get channel details](/docs/api/rest/reference/https:/developers.zoom.us/docs/api/methods/#operation/getChannelDetail)

### video_mgmt_channels:read:admin

View video channel information

**Associated APIs:**

- [List channel permissions](/docs/api/rest/reference/https:/developers.zoom.us/docs/api/methods/#operation/listChannelPermissions)
- [Get channel details](/docs/api/rest/reference/https:/developers.zoom.us/docs/api/methods/#operation/getChannelDetail)
- [List channel playlists](/docs/api/rest/reference/https:/developers.zoom.us/docs/api/methods/#operation/ListChannelPlaylists)
- [List channel videos](/docs/api/rest/reference/https:/developers.zoom.us/docs/api/methods/#operation/ListChannelVideos)
- [List channels](/docs/api/rest/reference/https:/developers.zoom.us/docs/api/methods/#operation/listVideoChannels)

### video_mgmt_channels:write

Manage video channels

**Associated APIs:**

- [Add channel playlists](/docs/api/rest/reference/https:/developers.zoom.us/docs/api/methods/#operation/AddChannelPlaylists)
- [Delete channel](/docs/api/rest/reference/https:/developers.zoom.us/docs/api/methods/#operation/DeleteChannel)
- [Channel actions](/docs/api/rest/reference/https:/developers.zoom.us/docs/api/methods/#operation/channelActions)
- [Update channel](/docs/api/rest/reference/https:/developers.zoom.us/docs/api/methods/#operation/UpdateVideoChannel)
- [Create a channel](/docs/api/rest/reference/https:/developers.zoom.us/docs/api/methods/#operation/createChannel)
- [Delete channel videos](/docs/api/rest/reference/https:/developers.zoom.us/docs/api/methods/#operation/DeleteChannelVideos)
- [Create channel permissions](/docs/api/rest/reference/https:/developers.zoom.us/docs/api/methods/#operation/createChannelPermissions)
- [Delete channel permissions](/docs/api/rest/reference/https:/developers.zoom.us/docs/api/methods/#operation/DeleteChannelPermissions)
- [Add channel videos](/docs/api/rest/reference/https:/developers.zoom.us/docs/api/methods/#operation/AddChannelVideos)
- [Delete channel playlists](/docs/api/rest/reference/https:/developers.zoom.us/docs/api/methods/#operation/DeleteChannelPlaylists)
- [Update channel permissions](/docs/api/rest/reference/https:/developers.zoom.us/docs/api/methods/#operation/updateChannelPermissions)

### video_mgmt_channels:write:admin

Manage video channels

**Associated APIs:**

- [Add channel playlists](/docs/api/rest/reference/https:/developers.zoom.us/docs/api/methods/#operation/AddChannelPlaylists)
- [Channel actions](/docs/api/rest/reference/https:/developers.zoom.us/docs/api/methods/#operation/channelActions)
- [Update channel](/docs/api/rest/reference/https:/developers.zoom.us/docs/api/methods/#operation/UpdateVideoChannel)
- [Delete channel permissions](/docs/api/rest/reference/https:/developers.zoom.us/docs/api/methods/#operation/DeleteChannelPermissions)
- [Add channel videos](/docs/api/rest/reference/https:/developers.zoom.us/docs/api/methods/#operation/AddChannelVideos)
- [Delete channel videos](/docs/api/rest/reference/https:/developers.zoom.us/docs/api/methods/#operation/DeleteChannelVideos)
- [Update channel permissions](/docs/api/rest/reference/https:/developers.zoom.us/docs/api/methods/#operation/updateChannelPermissions)
- [Create a channel](/docs/api/rest/reference/https:/developers.zoom.us/docs/api/methods/#operation/createChannel)
- [Create channel permissions](/docs/api/rest/reference/https:/developers.zoom.us/docs/api/methods/#operation/createChannelPermissions)
- [Delete channel playlists](/docs/api/rest/reference/https:/developers.zoom.us/docs/api/methods/#operation/DeleteChannelPlaylists)
- [Delete channel](/docs/api/rest/reference/https:/developers.zoom.us/docs/api/methods/#operation/DeleteChannel)

### video_mgmt_file:write

Upload a file to video management

**Associated APIs:**

- [Upload file for video management](/docs/api/rest/reference/https:/developers.zoom.us/docs/api/methods/#operation/uploadVODtFile)

### video_mgmt_file:write:admin

Upload a file to video management

**Associated APIs:**

- [Upload file for video management](/docs/api/rest/reference/https:/developers.zoom.us/docs/api/methods/#operation/uploadVODtFile)

### video_mgmt_playlists:read

View playlists

**Associated APIs:**

- [List playlist videos](/docs/api/rest/reference/https:/developers.zoom.us/docs/api/methods/#operation/ListPlaylistVideos)
- [List playlists](/docs/api/rest/reference/https:/developers.zoom.us/docs/api/methods/#operation/ListPlaylists)

### video_mgmt_playlists:read:admin

View playlists

**Associated APIs:**

- [List playlists](/docs/api/rest/reference/https:/developers.zoom.us/docs/api/methods/#operation/ListPlaylists)
- [List playlist videos](/docs/api/rest/reference/https:/developers.zoom.us/docs/api/methods/#operation/ListPlaylistVideos)

### video_mgmt_playlists:write

Manage playlists

**Associated APIs:**

- [Delete playlist videos](/docs/api/rest/reference/https:/developers.zoom.us/docs/api/methods/#operation/DeletePlaylistVideos)
- [Delete playlist](/docs/api/rest/reference/https:/developers.zoom.us/docs/api/methods/#operation/DeletePlaylist)
- [Create a playlist](/docs/api/rest/reference/https:/developers.zoom.us/docs/api/methods/#operation/createPlaylist)
- [Update playlist](/docs/api/rest/reference/https:/developers.zoom.us/docs/api/methods/#operation/UpdatePlaylist)
- [Add playlist videos](/docs/api/rest/reference/https:/developers.zoom.us/docs/api/methods/#operation/AddPlaylistVideos)

### video_mgmt_playlists:write:admin

Manage playlists

**Associated APIs:**

- [Create a playlist](/docs/api/rest/reference/https:/developers.zoom.us/docs/api/methods/#operation/createPlaylist)
- [Delete playlist](/docs/api/rest/reference/https:/developers.zoom.us/docs/api/methods/#operation/DeletePlaylist)
- [Update playlist](/docs/api/rest/reference/https:/developers.zoom.us/docs/api/methods/#operation/UpdatePlaylist)
- [Delete playlist videos](/docs/api/rest/reference/https:/developers.zoom.us/docs/api/methods/#operation/DeletePlaylistVideos)
- [Add playlist videos](/docs/api/rest/reference/https:/developers.zoom.us/docs/api/methods/#operation/AddPlaylistVideos)

### video_mgmt_videos:read

View video information

**Associated APIs:**

- [List all videos](/docs/api/rest/reference/https:/developers.zoom.us/docs/api/methods/#operation/ListAllVideos)

### video_mgmt_videos:read:admin

View video information

**Associated APIs:**

- [List all videos](/docs/api/rest/reference/https:/developers.zoom.us/docs/api/methods/#operation/ListAllVideos)
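
Each Video Management scope comes in a pair, with and without `:admin`, and both members list the same APIs. Not every resource has both actions: `file` is write-only and `videos` is read-only. A minimal sketch that builds these names and rejects combinations not listed here; `VIDEO_ACTIONS` and `video_scope` are hypothetical names, and joining scopes with spaces assumes the OAuth 2.0 convention.

```python
# Hypothetical table of the resource/action pairs listed in this section.
VIDEO_ACTIONS = {
    "channels": ("read", "write"),
    "file": ("write",),
    "playlists": ("read", "write"),
    "videos": ("read",),
}


def video_scope(resource: str, action: str, admin: bool = False) -> str:
    """Hypothetical helper: build a video_mgmt scope name or raise."""
    if action not in VIDEO_ACTIONS.get(resource, ()):
        raise ValueError(f"no listed scope for {resource}:{action}")
    scope = f"video_mgmt_{resource}:{action}"
    # The admin variant appends a fixed suffix to the same name.
    return f"{scope}:admin" if admin else scope


# Assumption: scopes are joined with spaces, as in OAuth 2.0.
requested = " ".join([
    video_scope("file", "write"),
    video_scope("playlists", "read", admin=True),
])
print(requested)  # video_mgmt_file:write video_mgmt_playlists:read:admin
```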

## ZoomCommerce

### zoom_commerce:read:admin

Zoom Commerce API read access for account admins

**Associated APIs:**

- [Gets all quotes for a Zoom partner](/docs/api/rest/reference/commerce/methods/#operation/getAllQuotes)
- [Gets all valid Deal Registrations for a partner](/docs/api/rest/reference/commerce/methods/#operation/getAllDealRegs)
- [Get the list of all accounts associated with a Zoom Partner/Sub-Reseller, by the account type](/docs/api/rest/reference/commerce/methods/#operation/getAllAccounts)
- [Gets details of all files associated with a quote or deal registration](/docs/api/rest/reference/commerce/methods/#operation/allFileDetails)
- [Get detailed information about a specific invoice for a distributor or a reseller](/docs/api/rest/reference/commerce/methods/#operation/getInvoiceDetail)
- [Gets the PDF document for the billing document ID](/docs/api/rest/reference/commerce/methods/#operation/downloadBillingDoc)
- [Gets details of a deal registration by the deal registration](/docs/api/rest/reference/commerce/methods/#operation/getDealRegDetails)
- [Retrieves all valid Zoom Campaigns which a deal registration can be associated with.](/docs/api/rest/reference/commerce/methods/#operation/getCampaigns)
- [Gets the details for a Zoom product or offer.](/docs/api/rest/reference/commerce/methods/#operation/getOfferDetail)
- [Gets all orders for a Zoom partner.](/docs/api/rest/reference/commerce/methods/#operation/getAllOrders)
- [Download a file associated with a quote or deal registration.](/docs/api/rest/reference/commerce/methods/#operation/downloadFile.)
- [Gets Zoom Product Catalog for a Zoom Partner](/docs/api/rest/reference/commerce/methods/#operation/getOffers)
- [Get trial details for an end customer by their Zoom account number or the trial ID](/docs/api/rest/reference/commerce/methods/#operation/getTrialDetails)
- [Gets subscription details for a given subscription number](/docs/api/rest/reference/commerce/methods/#operation/getSubscriptionDetails)
- [Gets all billing documents for a distributor or a reseller](/docs/api/rest/reference/commerce/methods/#operation/getAllBillingDocs)
- [Get order details by order reference ID](/docs/api/rest/reference/commerce/methods/#operation/getOrderDetails)
- [Get quote details by quote reference ID](/docs/api/rest/reference/commerce/methods/#operation/getQuoteDetails)
- [Gets subscription changes/versions for a given subscription number.](/docs/api/rest/reference/commerce/methods/#operation/getSubscriptionVersions)
- [Get trial subscriptions for a Zoom partner](/docs/api/rest/reference/commerce/methods/#operation/getAllTrialSubscriptions)
- [Get the account details for a Zoom Partner/Subreseller/End Customer](/docs/api/rest/reference/commerce/methods/#operation/getAccountDetails)
- [Gets the pricebook in a downloadable file](/docs/api/rest/reference/commerce/methods/#operation/downloadPricebook)
- [Gets paid subscriptions for a Zoom partner.](/docs/api/rest/reference/commerce/methods/#operation/getAllSubscriptions)

### zoom_commerce:write:admin

Zoom Commerce API write access for account admins

**Associated APIs:**

- [Create an end customer account](/docs/api/rest/reference/commerce/methods/#operation/createAccount)
- [Update a subscription quote for a Zoom partner](/docs/api/rest/reference/commerce/methods/#operation/updateQuote)
- [Preview delta order metrics and subscriptions in an order](/docs/api/rest/reference/commerce/methods/#operation/createOrderPreview)
- [Upload an attachment pdf file in context of a deal registration or quote](/docs/api/rest/reference/commerce/methods/#operation/uploadFile)
- [Updates an existing deal registration](/docs/api/rest/reference/commerce/methods/#operation/Updatesanexistingdealregistration)
- [Create a subscription order for a Zoom partner](/docs/api/rest/reference/commerce/methods/#operation/createOrder)
- [Preview delta quote metrics and subscriptions in a quote](/docs/api/rest/reference/commerce/methods/#operation/createQuotePreview)
- [Add contacts to an existing end customer or your own account.](/docs/api/rest/reference/commerce/methods/#operation/addAccountContact)
- [Creates a new deal registration for a partner](/docs/api/rest/reference/commerce/methods/#operation/createDealReg)
- [Create a subscription quote for a Zoom Partner](/docs/api/rest/reference/commerce/methods/#operation/createQuote)
- [Submits a subscription quote for provisioning](/docs/api/rest/reference/commerce/methods/#operation/provisionQuote)

## ZoomVirtualAgent

### zva:read:km_kbs

View your knowledge bases and articles

**Associated APIs:**

- [Get article](/docs/api/rest/reference/virtual-agent/methods/#operation/GetArticle)
- [Get articles](/docs/api/rest/reference/virtual-agent/methods/#operation/GetArticles)
- [Get sync](/docs/api/rest/reference/virtual-agent/methods/#operation/GetSync)

### zva:write:km_kbs

View and manage your knowledge bases and articles

**Associated APIs:**

- [Create sync request](/docs/api/rest/reference/virtual-agent/methods/#operation/CreateSyncRequest)
- [Create article](/docs/api/rest/reference/virtual-agent/methods/#operation/CreateArticle)
- [Delete article](/docs/api/rest/reference/virtual-agent/methods/#operation/DeleteArticle)
- [Update article](/docs/api/rest/reference/virtual-agent/methods/#operation/UpdateArticle)
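
In `zva:read:km_kbs` and `zva:write:km_kbs` the third segment names a resource, not an access level such as `admin` or `master`, so code that splits scope names by position can misread them. A minimal sketch of a parser that tells the two apart, assuming `admin` and `master` are the only level suffixes; `Scope`, `parse_scope`, and the field names are hypothetical.

```python
from typing import NamedTuple, Optional

# Assumption: these are the only suffixes that denote an access level.
LEVELS = {"admin", "master"}


class Scope(NamedTuple):
    """Hypothetical record for the segments of a classic scope name."""
    prefix: str
    action: Optional[str]
    resource: Optional[str]
    level: Optional[str]


def parse_scope(name: str) -> Scope:
    parts = name.split(":")
    # Strip a trailing level suffix first so it is never read as a resource.
    level = parts.pop() if parts[-1] in LEVELS else None
    action = parts[1] if len(parts) > 1 else None
    resource = parts[2] if len(parts) > 2 else None
    return Scope(parts[0], action, resource, level)


print(parse_scope("zva:read:km_kbs").resource)  # km_kbs
print(parse_scope("zoom_commerce:read:admin").level)  # admin
```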

### zva_report:read

View ZVA engagements

**Associated APIs:**

- [Get ZVA query details](/docs/api/rest/reference/virtual-agent/methods/#operation/GetZVAQueryDetails)
- [Get ZVA transcripts](/docs/api/rest/reference/virtual-agent/methods/#operation/GetZVATranscripts)
- [Get ZVA variable details](/docs/api/rest/reference/virtual-agent/methods/#operation/GetZVAengagementvariabledetails)
- [Get ZVA engagements](/docs/api/rest/reference/virtual-agent/methods/#operation/GetZVAEngagements)
- [Get ZVA Surveys](/docs/api/rest/reference/virtual-agent/methods/#operation/GetZVASurveys)

## workforce_management

### workforce_management:read:admin

View workforce management information

