# Zoom OAuth Environment Variables

## Standard `.env` keys

| Variable | Required | Used for | Where to find |
| --- | --- | --- | --- |
| `ZOOM_CLIENT_ID` | Yes | OAuth client identity | Zoom Marketplace -> OAuth app -> App Credentials |
| `ZOOM_CLIENT_SECRET` | Yes | OAuth client secret | Zoom Marketplace -> OAuth app -> App Credentials |
| `ZOOM_REDIRECT_URI` | User-level OAuth | Authorization code callback | Zoom Marketplace -> OAuth redirect/allow list |
| `ZOOM_ACCOUNT_ID` | S2S OAuth | Account-level token grant | Zoom Marketplace -> Server-to-Server OAuth app credentials |
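
Because the required keys differ by flow, it can help to check them once at startup. The following is a minimal sketch, assuming the `.env` values are already loaded into the process environment. The function `load_zoom_config` and the flow labels `"user"` and `"s2s"` are hypothetical names.

```python
import os
from typing import Mapping

# Keys that every flow needs, per the table.
COMMON_KEYS = ("ZOOM_CLIENT_ID", "ZOOM_CLIENT_SECRET")

# Extra keys per flow. The labels "user" and "s2s" are hypothetical.
FLOW_KEYS = {
    "user": ("ZOOM_REDIRECT_URI",),
    "s2s": ("ZOOM_ACCOUNT_ID",),
}


def load_zoom_config(flow: str, env: Mapping[str, str] = os.environ) -> dict:
    """Hypothetical helper: return the keys `flow` needs, or raise if any is unset."""
    if flow not in FLOW_KEYS:
        raise ValueError(f"unknown flow: {flow}")
    required = COMMON_KEYS + FLOW_KEYS[flow]
    # Treat empty strings as missing, since `KEY=` in .env yields "".
    missing = [key for key in required if not env.get(key)]
    if missing:
        # Report key names only, so secret values never reach the logs.
        raise RuntimeError("missing variables: " + ", ".join(missing))
    return {key: env[key] for key in required}
```

For example, `load_zoom_config("s2s")` requires `ZOOM_ACCOUNT_ID` but ignores `ZOOM_REDIRECT_URI`.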

## Runtime-only values

- `ZOOM_AUTH_CODE`
- `ZOOM_ACCESS_TOKEN`
- `ZOOM_REFRESH_TOKEN`

Obtain these values from the OAuth flow at runtime instead of hard-coding them in `.env`, and keep them in secure storage.
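
One way to handle the tokens in memory is to track their expiry and keep them out of debug output. This sketch assumes the token response uses the standard OAuth 2.0 fields `access_token`, `expires_in` (seconds), and an optional `refresh_token`. The `ZoomTokens` class and the 60-second margin are hypothetical, and persistence to a secret store is left out.

```python
import time
from dataclasses import dataclass, field
from typing import Optional


@dataclass
class ZoomTokens:
    """Hypothetical in-memory holder for runtime-only token values."""

    # repr=False keeps token values out of repr() output.
    access_token: str = field(repr=False)
    expires_at: float
    refresh_token: Optional[str] = field(default=None, repr=False)

    @classmethod
    def from_response(cls, payload: dict, now: Optional[float] = None) -> "ZoomTokens":
        # Assumption: payload uses standard OAuth 2.0 token response field names.
        now = time.time() if now is None else now
        return cls(
            access_token=payload["access_token"],
            expires_at=now + float(payload["expires_in"]),
            refresh_token=payload.get("refresh_token"),
        )

    def needs_renewal(self, now: Optional[float] = None, margin: float = 60.0) -> bool:
        # Renew slightly early (hypothetical margin) so in-flight calls do not expire.
        now = time.time() if now is None else now
        return now >= self.expires_at - margin
```

Converting the relative `expires_in` to an absolute timestamp means the check stays valid after the value is saved and reloaded.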

## Notes

- Use S2S OAuth for account-level access that does not require user consent.
- Use the Authorization Code flow when acting on behalf of a Zoom user.
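
The sketch below shows where each variable might fit in the token request for the two flows. It builds the requests without sending them. The token URL, the `account_credentials` grant type, the `account_id` parameter, and HTTP Basic client authentication are assumptions to verify against Zoom's current OAuth documentation. The function names are hypothetical.

```python
import base64
import urllib.parse
import urllib.request
from typing import Mapping

# Assumption: Zoom's token endpoint. Verify against current Zoom docs.
TOKEN_URL = "https://zoom.us/oauth/token"


def _token_request(env: Mapping[str, str], params: dict) -> urllib.request.Request:
    """Hypothetical helper: build a form-encoded POST with client credentials."""
    # Assumption: the client authenticates with HTTP Basic (id:secret, base64).
    pair = f"{env['ZOOM_CLIENT_ID']}:{env['ZOOM_CLIENT_SECRET']}"
    basic = base64.b64encode(pair.encode()).decode()
    return urllib.request.Request(
        TOKEN_URL,
        data=urllib.parse.urlencode(params).encode(),
        headers={
            "Authorization": f"Basic {basic}",
            "Content-Type": "application/x-www-form-urlencoded",
        },
        method="POST",
    )


def s2s_token_request(env: Mapping[str, str]) -> urllib.request.Request:
    """Hypothetical helper for S2S OAuth: no user consent step."""
    # Assumption: grant type and parameter name for the account-level grant.
    return _token_request(env, {
        "grant_type": "account_credentials",
        "account_id": env["ZOOM_ACCOUNT_ID"],
    })


def auth_code_token_request(env: Mapping[str, str], code: str) -> urllib.request.Request:
    """Hypothetical helper: exchange the code delivered to the redirect URI."""
    # `code` is the runtime-only ZOOM_AUTH_CODE value, passed in by the caller.
    return _token_request(env, {
        "grant_type": "authorization_code",
        "code": code,
        "redirect_uri": env["ZOOM_REDIRECT_URI"],
    })
```

Passing `os.environ` as `env` and handing the result to `urllib.request.urlopen` would send the request. Under these assumptions both flows share the same client credentials handling and differ only in the grant parameters.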
