# Granular OAuth Scopes

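> Source: https://developers.zoom.us/docs/integrations/oauth-scopes-granular/
>
> Endpoint links are site-relative paths that appear to resolve against `https://developers.zoom.us`.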

## Conference Room Connector (CRC)

### Account

| API Endpoint | Granular Scopes |
|--------------|-----------------|
| [Get Cisco/Polycom Room Account Setting](/docs/api/rest/reference/crc/methods/#operation/getCiscoPolycomRoomAccountSetting) | `crc:read:rooms_account_settings:admin` |
| [Get Cisco/Polycom Room Account Setting](/docs/api/rest/reference/crc/ma/#operation/getCiscoPolycomRoomAccountSetting) | `crc:read:rooms_account_settings:master` |
| [Update Cisco/Polycom Room Account Setting](/docs/api/rest/reference/crc/methods/#operation/UpdateCiscoPolycomRoomAccountSetting) | `crc:update:rooms_account_settings:admin` |
| [Update Cisco/Polycom Room Account Setting](/docs/api/rest/reference/crc/ma/#operation/UpdateCiscoPolycomRoomAccountSetting) | `crc:update:rooms_account_settings:master` |
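
The scopes in this reference follow the colon-separated format `<service>:<action>:<data_claim>:<access>`, with an optional last segment such as `admin` or `master`. The following is a minimal parsing sketch based on that format. The field names (`service`, `action`, `data_claim`, `access`) come from the format, and the `parse_scope` helper is for illustration.

```python
from typing import NamedTuple, Optional


class Scope(NamedTuple):
    # Field names follow the format <service>:<action>:<data_claim>:<access>.
    service: str
    action: str
    data_claim: str
    access: Optional[str]  # None when the scope has no fourth segment


def parse_scope(value: str) -> Scope:
    """Hypothetical helper: split a granular scope into its segments."""
    parts = value.split(":")
    if len(parts) == 3:
        return Scope(*parts, None)
    if len(parts) == 4:
        return Scope(*parts)
    raise ValueError(f"unexpected scope shape: {value!r}")


scope = parse_scope("crc:update:rooms_account_settings:master")
print(scope.action, scope.access)  # prints: update master
```

The three-segment branch covers entries such as `contact_center:update:note`, which carry no access suffix.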

### API Connector

| API Endpoint | Granular Scopes |
|--------------|-----------------|
| [Get an API Connector's private key](/docs/api/rest/reference/crc/methods/#operation/GetanAPIConnector'sprivatekey) | `crc:read:apiconnector_private_key:admin` |
| [Get an API Connector's private key](/docs/api/rest/reference/crc/ma/#operation/GetanAPIConnector'sprivatekey) | `crc:read:apiconnector_private_key:master` |
| [Get an API Connector](/docs/api/rest/reference/crc/methods/#operation/GetAPIConnector) | `crc:read:apiconnector:admin` |
| [Get an API Connector](/docs/api/rest/reference/crc/ma/#operation/GetAPIConnector) | `crc:read:apiconnector:master` |
| [List API Connectors](/docs/api/rest/reference/crc/methods/#operation/GetListAPIConnectors) | `crc:read:list_apiconnectors:admin` |
| [List API Connectors](/docs/api/rest/reference/crc/ma/#operation/GetListAPIConnectors) | `crc:read:list_apiconnectors:master` |
| [Delete an API Connector](/docs/api/rest/reference/crc/methods/#operation/DeleteAPIConnector) | `crc:delete:apiconnector:admin` |
| [Delete an API Connector](/docs/api/rest/reference/crc/ma/#operation/DeleteAPIConnector) | `crc:delete:apiconnector:master` |
| [Create an API Connector](/docs/api/rest/reference/crc/methods/#operation/CreateAPIConnector) | `crc:write:apiconnector:admin` |
| [Create an API Connector](/docs/api/rest/reference/crc/ma/#operation/CreateAPIConnector) | `crc:write:apiconnector:master` |
| [Update an API Connector's private key](/docs/api/rest/reference/crc/methods/#operation/UpdateAPIConnectorPrivateKey) | `crc:update:apiconnector_private_key:admin` |
| [Update an API Connector's private key](/docs/api/rest/reference/crc/ma/#operation/UpdateAPIConnectorPrivateKey) | `crc:update:apiconnector_private_key:master` |
| [Update an API Connector](/docs/api/rest/reference/crc/methods/#operation/UpdateAPIConnector) | `crc:update:apiconnector:admin` |
| [Update an API Connector](/docs/api/rest/reference/crc/ma/#operation/UpdateAPIConnector) | `crc:update:apiconnector:master` |
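
Each API Connector operation is listed twice: the `/methods/` link uses an `:admin` scope and the `/ma/` link uses a `:master` scope. A minimal sketch of building a scope list for one level, assuming your tooling wants the space-delimited form defined in RFC 6749 section 3.3. The operation keys and `scope_list` are hypothetical names.

```python
# Scope stems copied from the table; the dictionary keys are hypothetical.
API_CONNECTOR = {
    "list": "crc:read:list_apiconnectors",
    "get": "crc:read:apiconnector",
    "get_private_key": "crc:read:apiconnector_private_key",
    "create": "crc:write:apiconnector",
    "update": "crc:update:apiconnector",
    "update_private_key": "crc:update:apiconnector_private_key",
    "delete": "crc:delete:apiconnector",
}


def scope_list(operations: list[str], level: str) -> str:
    """Hypothetical helper: join one scope per operation with spaces."""
    if level not in ("admin", "master"):
        raise ValueError(f"unsupported level: {level!r}")
    return " ".join(f"{API_CONNECTOR[op]}:{level}" for op in operations)


print(scope_list(["list", "get"], "admin"))
# prints: crc:read:list_apiconnectors:admin crc:read:apiconnector:admin
```

Listing connectors, reading one connector, and reading its private key are separate scopes, so an app that only lists connectors does not need the private key scope.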

### Cisco/Polycom Rooms

| API Endpoint | Granular Scopes |
|--------------|-----------------|
| [Get a Managed Room](/docs/api/rest/reference/crc/methods/#operation/GetaManagedRoom) | `crc:read:room:admin` |
| [Get a Managed Room](/docs/api/rest/reference/crc/ma/#operation/GetaManagedRoom) | `crc:read:room:master` |
| [Delete a Managed Room](/docs/api/rest/reference/crc/methods/#operation/Deleteamanagedroom) | `crc:delete:room:admin` |
| [Delete a Managed Room](/docs/api/rest/reference/crc/ma/#operation/Deleteamanagedroom) | `crc:delete:room:master` |
| [List Managed Rooms](/docs/api/rest/reference/crc/methods/#operation/ListManagedRooms) | `crc:read:list_rooms:admin` |
| [List Managed Rooms](/docs/api/rest/reference/crc/ma/#operation/ListManagedRooms) | `crc:read:list_rooms:master` |
| [Update a Managed Room](/docs/api/rest/reference/crc/methods/#operation/UpdateaManagedRoom) | `crc:update:room:admin` |
| [Update a Managed Room](/docs/api/rest/reference/crc/ma/#operation/UpdateaManagedRoom) | `crc:update:room:master` |
| [Create a Managed Room](/docs/api/rest/reference/crc/methods/#operation/CreateaManagedRoom) | `crc:write:room:admin` |
| [Create a Managed Room](/docs/api/rest/reference/crc/ma/#operation/CreateaManagedRoom) | `crc:write:room:master` |

### Participant

| API Endpoint | Granular Scopes |
|--------------|-----------------|
| [Get participant identifier code](/docs/api/rest/reference/crc/methods/#operation/get_participant_identifier_code) | `crc:read:participant_identifier_code:admin`, `crc:read:participant_identifier_code:master` |

### Room Template

| API Endpoint | Granular Scopes |
|--------------|-----------------|
| [Delete a Room Template](/docs/api/rest/reference/crc/methods/#operation/Deletearoomtemplate) | `crc:delete:rooms_template:admin` |
| [Delete a Room Template](/docs/api/rest/reference/crc/ma/#operation/Deletearoomtemplate) | `crc:delete:rooms_template:master` |
| [List Room Templates](/docs/api/rest/reference/crc/methods/#operation/ListRoomTemplates) | `crc:read:list_rooms_templates:admin` |
| [List Room Templates](/docs/api/rest/reference/crc/ma/#operation/ListRoomTemplates) | `crc:read:list_rooms_templates:master` |
| [Get a Room Template](/docs/api/rest/reference/crc/methods/#operation/GetaRoomTemplate) | `crc:read:rooms_template:admin` |
| [Get a Room Template](/docs/api/rest/reference/crc/ma/#operation/GetaRoomTemplate) | `crc:read:rooms_template:master` |
| [Create a Room Template](/docs/api/rest/reference/crc/methods/#operation/CreateaRoomTemplate) | `crc:write:rooms_template:admin` |
| [Create a Room Template](/docs/api/rest/reference/crc/ma/#operation/CreateaRoomTemplate) | `crc:write:rooms_template:master` |
| [Update a Room Template](/docs/api/rest/reference/crc/methods/#operation/UpdateaRoomTemplate) | `crc:update:rooms_template:admin` |
| [Update a Room Template](/docs/api/rest/reference/crc/ma/#operation/UpdateaRoomTemplate) | `crc:update:rooms_template:master` |
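
Every data row has the same shape, so the tables can be loaded into a lookup instead of retyped. A minimal sketch that parses one row, assuming the relative links resolve against `https://developers.zoom.us` (the host of the source page). `parse_row` is a hypothetical helper.

```python
import re
from typing import Optional
from urllib.parse import urljoin

BASE_URL = "https://developers.zoom.us"  # assumption: host for relative links
ROW = re.compile(r"^\| \[(?P<name>[^\]]+)\]\((?P<path>[^)]+)\) \| (?P<cell>.+) \|$")


def parse_row(line: str) -> Optional[dict]:
    """Hypothetical helper: parse a data row, or return None for other lines."""
    match = ROW.match(line.strip())
    if match is None:
        return None  # headings, header rows, and separator rows
    return {
        "name": match["name"],
        "url": urljoin(BASE_URL, match["path"]),
        # Each scope in the cell is wrapped in backticks.
        "scopes": re.findall(r"`([^`]+)`", match["cell"]),
    }


row = parse_row(
    "| [Update a Room Template]"
    "(/docs/api/rest/reference/crc/ma/#operation/UpdateaRoomTemplate)"
    " | `crc:update:rooms_template:master` |"
)
print(row["scopes"])  # prints: ['crc:update:rooms_template:master']
```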

## Contact Center

### Address Books

| API Endpoint | Granular Scopes |
|--------------|-----------------|
| [Create an address book custom field](/docs/api/rest/reference/contact-center/methods/#operation/Createacustomfield) | `contact_center:write:address_book_custom_field:admin` |
| [Get an address book](/docs/api/rest/reference/contact-center/methods/#operation/getAddressBook) | `contact_center:read:address_book:admin` |
| [Create an address book](/docs/api/rest/reference/contact-center/methods/#operation/createAddressBook) | `contact_center:write:address_book:admin` |
| [Get an address book's custom field](/docs/api/rest/reference/contact-center/methods/#operation/Getaaddressbookcustomfield) | `contact_center:read:address_book_custom_field:admin` |
| [Update an address book](/docs/api/rest/reference/contact-center/methods/#operation/updateAddressBook) | `contact_center:update:address_book:admin` |
| [Get an address book unit](/docs/api/rest/reference/contact-center/methods/#operation/getUnit) | `contact_center:read:address_book_unit:admin` |
| [Delete an address book](/docs/api/rest/reference/contact-center/methods/#operation/deleteAddressBook) | `contact_center:delete:address_book:admin` |
| [Delete an address book unit](/docs/api/rest/reference/contact-center/methods/#operation/deleteUnit) | `contact_center:delete:address_book_unit:admin` |
| [Delete an address book custom field](/docs/api/rest/reference/contact-center/methods/#operation/Deleteancustomfield) | `contact_center:delete:address_book_custom_field:admin` |
| [List address book units](/docs/api/rest/reference/contact-center/methods/#operation/listUnits) | `contact_center:read:list_address_book_units:admin` |
| [Update an address book contact](/docs/api/rest/reference/contact-center/methods/#operation/updateContact) | `contact_center:update:address_book_contact:admin` |
| [List an address book's custom fields](/docs/api/rest/reference/contact-center/methods/#operation/Listaddressbookcustomfields) | `contact_center:read:address_book_custom_field:admin` |
| [Create an address book contact](/docs/api/rest/reference/contact-center/methods/#operation/createContact) | `contact_center:write:address_book_contact:admin` |
| [Update an address book unit](/docs/api/rest/reference/contact-center/methods/#operation/updateUnit) | `contact_center:update:address_book_unit:admin` |
| [Create an address book unit](/docs/api/rest/reference/contact-center/methods/#operation/createUnit) | `contact_center:write:address_book_unit:admin` |
| [List address book contacts](/docs/api/rest/reference/contact-center/methods/#operation/listContacts) | `contact_center:read:list_address_book_contacts:admin` |
| [Get an address book contact](/docs/api/rest/reference/contact-center/methods/#operation/getContact) | `contact_center:read:address_book_contact:admin` |
| [List address books](/docs/api/rest/reference/contact-center/methods/#operation/listAddressBooks) | `contact_center:read:list_address_books:admin` |
| [Update an address book custom field](/docs/api/rest/reference/contact-center/methods/#operation/Updateacustomfield) | `contact_center:update:address_book_custom_field:admin` |
| [Delete an address book contact](/docs/api/rest/reference/contact-center/methods/#operation/contactDelete) | `contact_center:delete:address_book_contact:admin` |
| [List a contact's custom fields](/docs/api/rest/reference/contact-center/methods/#operation/ListContactCustomFields) | `contact_center:read:address_book_custom_field:admin` |
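
Several address book endpoints share a scope, so the number of scopes to request can be smaller than the number of endpoints called. A minimal sketch that deduplicates them, keyed by the operation IDs in the links above. `required_scopes` is a hypothetical helper.

```python
# Operation IDs and scopes copied from the Address Books table (subset).
SCOPE_BY_OPERATION = {
    "Getaaddressbookcustomfield": "contact_center:read:address_book_custom_field:admin",
    "Listaddressbookcustomfields": "contact_center:read:address_book_custom_field:admin",
    "ListContactCustomFields": "contact_center:read:address_book_custom_field:admin",
    "listContacts": "contact_center:read:list_address_book_contacts:admin",
    "getContact": "contact_center:read:address_book_contact:admin",
}


def required_scopes(operations: list[str]) -> list[str]:
    """Hypothetical helper: sorted, duplicate-free scopes for the operations."""
    return sorted({SCOPE_BY_OPERATION[op] for op in operations})


scopes = required_scopes(list(SCOPE_BY_OPERATION))
print(len(scopes))  # prints: 3
```

The three custom field reads collapse into one scope, while listing contacts and getting a single contact stay separate.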

### Agent Statuses

| API Endpoint | Granular Scopes |
|--------------|-----------------|
| [Get a system status](/docs/api/rest/reference/contact-center/methods/#operation/getAStatus) | `contact_center:read:system_status:admin` |
| [Create a system status](/docs/api/rest/reference/contact-center/methods/#operation/createSystemStatus) | `contact_center:write:system_status:admin` |
| [Update a system status](/docs/api/rest/reference/contact-center/methods/#operation/updateSystemStatus) | `contact_center:update:system_status:admin` |
| [Delete a system status](/docs/api/rest/reference/contact-center/methods/#operation/deleteSystemStatus) | `contact_center:delete:system_status:admin` |
| [List system statuses](/docs/api/rest/reference/contact-center/methods/#operation/listSystemStatus) | `contact_center:read:list_system_statues:admin` |
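
Scope names cannot be reliably derived from endpoint names: the list scope here is spelled `list_system_statues`. RFC 6749 treats scopes as exact, case-sensitive strings, so a hand-typed variant would not match. A minimal sketch that checks a scope against the listed values, assuming they match what the Zoom App Marketplace accepts. `check_scope` is a hypothetical helper.

```python
from difflib import get_close_matches

# Copied verbatim from the table; assumed to match the live scope names.
KNOWN_SCOPES = [
    "contact_center:read:system_status:admin",
    "contact_center:write:system_status:admin",
    "contact_center:update:system_status:admin",
    "contact_center:delete:system_status:admin",
    "contact_center:read:list_system_statues:admin",
]


def check_scope(scope: str) -> tuple[bool, list[str]]:
    """Hypothetical helper: (is_listed, at most one close suggestion)."""
    if scope in KNOWN_SCOPES:
        return True, []
    return False, get_close_matches(scope, KNOWN_SCOPES, n=1)


listed, suggestions = check_scope("contact_center:read:list_system_statuses:admin")
print(listed, suggestions)
# prints: False ['contact_center:read:list_system_statues:admin']
```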

### Asset Library

| API Endpoint | Granular Scopes |
|--------------|-----------------|
| [List assets](/docs/api/rest/reference/contact-center/methods/#operation/listAssets) | `contact_center:read:asset_library:admin` |
| [Update an asset category](/docs/api/rest/reference/contact-center/methods/#operation/updateAnAssetCategory) | `contact_center:write:asset_library:admin` |
| [Create an asset](/docs/api/rest/reference/contact-center/methods/#operation/createAnAsset) | `contact_center:write:asset_library:admin` |
| [List asset categories](/docs/api/rest/reference/contact-center/methods/#operation/listAssetCategories) | `contact_center:read:asset_library:admin` |
| [Update an asset](/docs/api/rest/reference/contact-center/methods/#operation/updateAnAsset) | `contact_center:write:asset_library:admin` |
| [Delete an asset category](/docs/api/rest/reference/contact-center/methods/#operation/deleteAnAssetCategory) | `contact_center:delete:asset_library:admin` |
| [Delete an asset](/docs/api/rest/reference/contact-center/methods/#operation/deleteAnAsset) | `contact_center:delete:asset_library:admin` |
| [Get an asset](/docs/api/rest/reference/contact-center/methods/#operation/getAnAsset) | `contact_center:read:asset_library:admin` |
| [Create an asset category](/docs/api/rest/reference/contact-center/methods/#operation/createAnAssetCategory) | `contact_center:write:asset_library:admin` |
| [Duplicate an asset](/docs/api/rest/reference/contact-center/methods/#operation/duplicateAnAsset) | `contact_center:write:asset_library:admin` |
| [Delete asset items](/docs/api/rest/reference/contact-center/methods/#operation/Deleteassetitems) | `contact_center:write:asset_library:admin` |
| [Get an asset category](/docs/api/rest/reference/contact-center/methods/#operation/getAnAssetCategory) | `contact_center:read:asset_library:admin` |
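
The asset library uses only three scopes, and `write` covers more than creation: updates, duplication, and deleting asset items all map to it. A minimal sketch that inverts part of the table to show what each grant unlocks. `operations_by_scope` is a hypothetical helper.

```python
from collections import defaultdict

READ = "contact_center:read:asset_library:admin"
WRITE = "contact_center:write:asset_library:admin"
DELETE = "contact_center:delete:asset_library:admin"

# Operation IDs and scopes copied from the Asset Library table (subset).
ASSET_OPERATIONS = {
    "listAssets": READ,
    "createAnAsset": WRITE,
    "updateAnAsset": WRITE,
    "duplicateAnAsset": WRITE,
    "Deleteassetitems": WRITE,
    "deleteAnAsset": DELETE,
}


def operations_by_scope(table: dict[str, str]) -> dict[str, list[str]]:
    """Hypothetical helper: group operation IDs under the scope they need."""
    grouped = defaultdict(list)
    for operation, scope in table.items():
        grouped[scope].append(operation)
    return dict(grouped)


print(operations_by_scope(ASSET_OPERATIONS)[WRITE])
# prints: ['createAnAsset', 'updateAnAsset', 'duplicateAnAsset', 'Deleteassetitems']
```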

### Call Control

| API Endpoint | Granular Scopes |
|--------------|-----------------|
| [Command control of a user](/docs/api/rest/reference/contact-center/methods/#operation/userControl) | `contact_center:write:user_control:admin` |
| [List a user's devices](/docs/api/rest/reference/contact-center/methods/#operation/Listuserdevices) | `contact_center:read:user_device:admin` |
| [Control an engagement's recording](/docs/api/rest/reference/contact-center/methods/#operation/engagementRecordingControl) | `contact_center:update:engagement_recording_control:admin` |

### Campaigns

| API Endpoint | Granular Scopes |
|--------------|-----------------|
| [Create an outbound campaign](/docs/api/rest/reference/contact-center/methods/#operation/createOutboundCampaign) | `contact_center:write:outbound_campaign:admin` |
| [List campaign contact list contacts](/docs/api/rest/reference/contact-center/methods/#operation/listCampaignContactListContacts) | `contact_center:read:outbound_campaign_contacts:admin` |
| [Get a campaign contact list](/docs/api/rest/reference/contact-center/methods/#operation/getCampaignContactList) | `contact_center:read:outbound_campaign_contactlist:admin` |
| [Delete an outbound campaign](/docs/api/rest/reference/contact-center/methods/#operation/deleteOutboundCampaign) | `contact_center:delete:outbound_campaign:admin` |
| [Create a campaign contact list's contact](/docs/api/rest/reference/contact-center/methods/#operation/createCampaignContactListContact) | `contact_center:write:outbound_campaign_contacts:admin` |
| [Update an outbound campaign status](/docs/api/rest/reference/contact-center/methods/#operation/Updateanoutboundcampaignstatus) | `contact_center:update:outbound_campaign:admin` |
| [Update a campaign contact list](/docs/api/rest/reference/contact-center/methods/#operation/updateCampaignContactList) | `contact_center:update:outbound_campaign_contactlist:admin` |
| [Get an outbound campaign](/docs/api/rest/reference/contact-center/methods/#operation/getOutboundCampaign) | `contact_center:read:outbound_campaign:admin` |
| [Get a campaign contact list's contact](/docs/api/rest/reference/contact-center/methods/#operation/getCampaignContactListContact) | `contact_center:read:outbound_campaign_contacts:admin` |
| [Create a campaign contact list](/docs/api/rest/reference/contact-center/methods/#operation/createCampaignContactList) | `contact_center:write:outbound_campaign_contactlist:admin` |
| [List campaign contact lists](/docs/api/rest/reference/contact-center/methods/#operation/listCampaignContactLists) | `contact_center:read:outbound_campaign_contactlist:admin` |
| [List outbound campaigns](/docs/api/rest/reference/contact-center/methods/#operation/listOutboundCampaigns) | `contact_center:read:outbound_campaign:admin` |
| [Update a contact on a campaign contact list](/docs/api/rest/reference/contact-center/methods/#operation/updateCampaignContactListContact) | `contact_center:update:outbound_campaign_contacts:admin` |
| [Remove a campaign contact list](/docs/api/rest/reference/contact-center/methods/#operation/deleteCampaignContactList) | `contact_center:delete:outbound_campaign_contactlist:admin` |
| [Update an outbound campaign](/docs/api/rest/reference/contact-center/methods/#operation/updateOutboundCampaign) | `contact_center:update:outbound_campaign:admin` |
| [Remove a campaign contact list's contact](/docs/api/rest/reference/contact-center/methods/#operation/deleteCampaigncontactListContact) | `contact_center:delete:outbound_campaign_contacts:admin` |

### Dispositions

| API Endpoint | Granular Scopes |
|--------------|-----------------|
| [Create a disposition set](/docs/api/rest/reference/contact-center/methods/#operation/createSet) | `contact_center:write:disposition_set:admin` |
| [List disposition sets](/docs/api/rest/reference/contact-center/methods/#operation/listSets) | `contact_center:read:list_disposition_sets:admin` |
| [Get a disposition set](/docs/api/rest/reference/contact-center/methods/#operation/getSet) | `contact_center:read:disposition_set:admin` |
| [Create a disposition](/docs/api/rest/reference/contact-center/methods/#operation/createDisposition) | `contact_center:write:disposition:admin` |
| [Delete a disposition](/docs/api/rest/reference/contact-center/methods/#operation/deleteDisposition) | `contact_center:delete:disposition:admin` |
| [Update a disposition set](/docs/api/rest/reference/contact-center/methods/#operation/updateSet) | `contact_center:update:disposition_set:admin` |
| [List dispositions](/docs/api/rest/reference/contact-center/methods/#operation/listDispositions) | `contact_center:read:list_dispositions:admin` |
| [Delete a disposition set](/docs/api/rest/reference/contact-center/methods/#operation/deleteSet) | `contact_center:delete:disposition_set:admin` |
| [Update a disposition](/docs/api/rest/reference/contact-center/methods/#operation/updateDisposition) | `contact_center:update:disposition:admin` |
| [Get a disposition](/docs/api/rest/reference/contact-center/methods/#operation/getDisposition) | `contact_center:read:disposition:admin` |

### Engagements

| API Endpoint | Granular Scopes |
|--------------|-----------------|
| [Poll an engagement recording's status](/docs/api/rest/reference/contact-center/methods/#operation/EngagementRecordingStatus) | `contact_center:read:engagement_recording_status:admin` |
| [Update an engagement](/docs/api/rest/reference/contact-center/methods/#operation/updateEngagement) | `contact_center:update:engagement:admin` |
| [Get an engagement's events](/docs/api/rest/reference/contact-center/methods/#operation/getEngagementEvents) | `contact_center:read:engagement:admin` |
| [Start an engagement](/docs/api/rest/reference/contact-center/methods/#operation/Startworkitemengagement) | `contact_center:write:engagement:admin` |
| [List engagements](/docs/api/rest/reference/contact-center/methods/#operation/listEngagements) | `contact_center:read:list_engagements:admin` |
| [Get an engagement's survey](/docs/api/rest/reference/contact-center/methods/#operation/getEngagementSurvey) | `contact_center:read:engagement:admin` |
| [Get an engagement](/docs/api/rest/reference/contact-center/methods/#operation/getEngagement) | `contact_center:read:engagement:admin` |
| [Get an engagement's attachments](/docs/api/rest/reference/contact-center/methods/#operation/ListAttachments) | `contact_center:read:attachment:admin` |

### Flows

| API Endpoint | Granular Scopes |
|--------------|-----------------|
| [Import a flow](/docs/api/rest/reference/contact-center/methods/#operation/ImportFlow) | `contact_center:write:flow:admin` |
| [Remove flow entry points](/docs/api/rest/reference/contact-center/methods/#operation/RemoveFlowEntryPoints) | `contact_center:delete:flow:admin` |
| [List flows](/docs/api/rest/reference/contact-center/methods/#operation/listFlows) | `contact_center:read:list_flows:admin` |
| [List a flow's entry points](/docs/api/rest/reference/contact-center/methods/#operation/ListFlowEntryPoints) | `contact_center:read:flow:admin` |
| [List entry points](/docs/api/rest/reference/contact-center/methods/#operation/ListentryPoints) | `contact_center:read:flow:admin` |
| [Add flow entry points](/docs/api/rest/reference/contact-center/methods/#operation/AddFlowEntryPoints) | `contact_center:write:flow:admin` |
| [Edit a flow](/docs/api/rest/reference/contact-center/methods/#operation/EditFlow) | `contact_center:update:flow:admin` |
| [Get a flow](/docs/api/rest/reference/contact-center/methods/#operation/getAFlow) | `contact_center:read:flow:admin` |
| [Delete a flow](/docs/api/rest/reference/contact-center/methods/#operation/DeleteFlow) | `contact_center:delete:flow:admin` |
| [Publish a flow](/docs/api/rest/reference/contact-center/methods/#operation/PublishFlow) | `contact_center:update:flow:admin` |
| [Export a flow](/docs/api/rest/reference/contact-center/methods/#operation/ExportFlow) | `contact_center:read:flow:admin` |
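
A multi-step job such as export, import, then publish spans three flow scopes, so it helps to check them all before the first call. A minimal sketch, assuming the token response exposes granted scopes as a space-delimited `scope` string as described in RFC 6749. The sample response and `missing_scopes` are hypothetical.

```python
# Operation IDs and scopes copied from the Flows table.
WORKFLOW = [
    ("ExportFlow", "contact_center:read:flow:admin"),
    ("ImportFlow", "contact_center:write:flow:admin"),
    ("PublishFlow", "contact_center:update:flow:admin"),
]


def missing_scopes(token_response: dict, workflow: list[tuple[str, str]]) -> dict:
    """Hypothetical helper: map each blocked operation to the scope it lacks."""
    # Assumption: granted scopes arrive as one space-delimited string.
    granted = set(token_response.get("scope", "").split())
    return {op: scope for op, scope in workflow if scope not in granted}


# Hypothetical token response, trimmed to the field used here.
token = {"scope": "contact_center:read:flow:admin contact_center:write:flow:admin"}
print(missing_scopes(token, WORKFLOW))
# prints: {'PublishFlow': 'contact_center:update:flow:admin'}
```

Failing early avoids leaving an imported flow unpublished because the last step was not authorized.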

### Inboxes

| API Endpoint | Granular Scopes |
|--------------|-----------------|
| [Create an inbox](/docs/api/rest/reference/contact-center/methods/#operation/inboxCreate) | `contact_center:write:inbox:admin` |
| [List an account's inbox messages](/docs/api/rest/reference/contact-center/methods/#operation/listInboxesMessages) | `contact_center:read:inbox_messages:admin` |
| [Unassign inbox access users](/docs/api/rest/reference/contact-center/methods/#operation/unassignInboxUsers) | `contact_center:delete:inbox_user:admin` |
| [Update an inbox](/docs/api/rest/reference/contact-center/methods/#operation/inboxUpdate) | `contact_center:update:inbox:admin` |
| [Delete inboxes](/docs/api/rest/reference/contact-center/methods/#operation/inboxesDelete) | `contact_center:delete:inbox:admin` |
| [Remove inbox access queues](/docs/api/rest/reference/contact-center/methods/#operation/unassignInboxQueues) | `contact_center:delete:inbox_queue:admin` |
| [Delete an inbox's messages](/docs/api/rest/reference/contact-center/methods/#operation/inboxMessagesDelete) | `contact_center:delete:inbox_messages:admin` |
| [Get the inbox email notification list](/docs/api/rest/reference/contact-center/methods/#operation/Getinboxemailnotificationlist) | `contact_center:read:inbox:admin` |
| [Get an inbox's users](/docs/api/rest/reference/contact-center/methods/#operation/listInboxUsers) | `contact_center:read:inbox_user:admin` |
| [Delete inbox messages](/docs/api/rest/reference/contact-center/methods/#operation/inboxesMessagesDelete) | `contact_center:delete:inbox_messages:admin` |
| [Assign inbox access users](/docs/api/rest/reference/contact-center/methods/#operation/assignInboxUsers) | `contact_center:write:inbox_user:admin` |
| [List an inbox's messages](/docs/api/rest/reference/contact-center/methods/#operation/listInboxMessages) | `contact_center:read:inbox_messages:admin` |
| [Get inbox access queues](/docs/api/rest/reference/contact-center/methods/#operation/listInboxQueues) | `contact_center:read:list_inbox_queues:admin` |
| [Update an inbox email notification](/docs/api/rest/reference/contact-center/methods/#operation/Updateaninboxemailnotification) | `contact_center:update:inbox:admin` |
| [Assign inbox access queues](/docs/api/rest/reference/contact-center/methods/#operation/assignInboxQueues) | `contact_center:write:inbox_queue:admin` |
| [List inboxes](/docs/api/rest/reference/contact-center/methods/#operation/listInbox) | `contact_center:read:list_inboxes:admin` |
| [Delete an inbox message](/docs/api/rest/reference/contact-center/methods/#operation/inboxMessageDelete) | `contact_center:delete:inbox_message:admin` |
| [Get an inbox](/docs/api/rest/reference/contact-center/methods/#operation/getInbox) | `contact_center:read:inbox:admin` |

### Logs

| API Endpoint | Granular Scopes |
|--------------|-----------------|
| [List message history](/docs/api/rest/reference/contact-center/methods/#operation/getMessageHistory) | `contact_center:read:messaging:admin` |
| [List work item message history](/docs/api/rest/reference/contact-center/methods/#operation/getWorkItemMessageHistory) | `contact_center:read:engagement_log:admin` |
| [List voice call logs](/docs/api/rest/reference/contact-center/methods/#operation/listVoiceCall) | `contact_center:read:voice_call_log:admin` |
| [List voice call logs](/docs/api/rest/reference/contact-center/ma/#operation/listVoiceCall) | `contact_center:read:voice_call_log:master` |
| [List email message history](/docs/api/rest/reference/contact-center/methods/#operation/getEmailMessageHistory) | `contact_center:read:engagement_log:admin` |
| [List SMS logs](/docs/api/rest/reference/contact-center/methods/#operation/listSMS) | `contact_center:read:sms_log:admin` |
| [List SMS logs](/docs/api/rest/reference/contact-center/ma/#operation/listSMS) | `contact_center:read:sms_log:master` |
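
Only voice call logs and SMS logs list a `:master` variant, so swapping the suffix on an arbitrary scope can produce a value that is not in this table. A minimal sketch that returns a scope only for listed levels. `log_scope` and the tuple layout are hypothetical.

```python
# Hypothetical layout: operation ID -> (scope stem, levels listed in the table).
LOG_SCOPES = {
    "getMessageHistory": ("contact_center:read:messaging", {"admin"}),
    "getWorkItemMessageHistory": ("contact_center:read:engagement_log", {"admin"}),
    "getEmailMessageHistory": ("contact_center:read:engagement_log", {"admin"}),
    "listVoiceCall": ("contact_center:read:voice_call_log", {"admin", "master"}),
    "listSMS": ("contact_center:read:sms_log", {"admin", "master"}),
}


def log_scope(operation: str, level: str) -> str:
    """Hypothetical helper: build the scope, rejecting unlisted levels."""
    stem, levels = LOG_SCOPES[operation]
    if level not in levels:
        raise LookupError(f"{operation} lists no :{level} scope")
    return f"{stem}:{level}"


print(log_scope("listSMS", "master"))  # prints: contact_center:read:sms_log:master
```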

### Messaging

| API Endpoint | Granular Scopes |
|--------------|-----------------|
| [Send a message](/docs/api/rest/reference/contact-center/methods/#operation/SendaMessage) | `contact_center:write:messaging:admin` |

### Notes

| API Endpoint | Granular Scopes |
|--------------|-----------------|
| [List notes](/docs/api/rest/reference/contact-center/methods/#operation/notes) | `contact_center:read:list_notes:admin` |
| [Get a note](/docs/api/rest/reference/contact-center/methods/#operation/getNote) | `contact_center:read:note:admin` |
| [Update a note](/docs/api/rest/reference/contact-center/methods/#operation/noteUpdate) | `contact_center:update:note` |
| [List engagement notes](/docs/api/rest/reference/contact-center/methods/#operation/engagementNotes) | `contact_center:read:list_notes:admin` |

### Operating Hours

| API Endpoint | Granular Scopes |
|--------------|-----------------|
| [Create business hours](/docs/api/rest/reference/contact-center/methods/#operation/businessHourCreate) | `contact_center:write:business_hour:admin` |
| [List the business hours' queues](/docs/api/rest/reference/contact-center/methods/#operation/listBusinessHourQueues) | `contact_center:read:business_hours_queue:admin` |
| [Update a closure set](/docs/api/rest/reference/contact-center/methods/#operation/closureSetUpdate) | `contact_center:update:closure_hour:admin` |
| [Create a closure set](/docs/api/rest/reference/contact-center/methods/#operation/closuresSetCreate) | `contact_center:write:closure_hour:admin` |
| [Update business hours](/docs/api/rest/reference/contact-center/methods/#operation/businessHourUpdate) | `contact_center:update:business_hour:admin` |
| [List business hours](/docs/api/rest/reference/contact-center/methods/#operation/listBusinessHours) | `contact_center:read:list_business_hours:admin` |
| [List the closures' queues](/docs/api/rest/reference/contact-center/methods/#operation/listClosureSetQueues) | `contact_center:read:closure_hour_queue:admin` |
| [Get a closure set](/docs/api/rest/reference/contact-center/methods/#operation/getAClosureSet) | `contact_center:read:closure_hour:admin` |
| [List the business hours' flows](/docs/api/rest/reference/contact-center/methods/#operation/listBusinessHourFlows) | `contact_center:read:business_hours_flow:admin` |
| [Delete business hours](/docs/api/rest/reference/contact-center/methods/#operation/businessHourDelete) | `contact_center:delete:business_hour:admin` |
| [Get business hours](/docs/api/rest/reference/contact-center/methods/#operation/getABusinessHour) | `contact_center:read:business_hour:admin` |
| [Delete a closure set](/docs/api/rest/reference/contact-center/methods/#operation/closureSetDelete) | `contact_center:delete:closure_hour:admin` |
| [List closures](/docs/api/rest/reference/contact-center/methods/#operation/listClosures) | `contact_center:read:list_closure_hours:admin` |
| [List the closures' flows](/docs/api/rest/reference/contact-center/methods/#operation/listClosureSetFlows) | `contact_center:read:clousre_hour_flow:admin` |

### Queues

| API Endpoint | Granular Scopes |
|--------------|-----------------|
| [Update a queue's operating hours](/docs/api/rest/reference/contact-center/methods/#operation/QueueOperatingHoursUpdate) | `contact_center:patch:queue_operating_hours:admin` |
| [Update a queue agent](/docs/api/rest/reference/contact-center/methods/#operation/updateQueueAgent) | `contact_center:update:queue_agent:admin` |
| [Unassign a queue agent](/docs/api/rest/reference/contact-center/methods/#operation/deleteQueueAgent) | `contact_center:delete:queue_agent:admin` |
| [Assign queue agents](/docs/api/rest/reference/contact-center/methods/#operation/assignQueueAgents) | `contact_center:write:queue_agent:admin` |
| [Delete a queue](/docs/api/rest/reference/contact-center/methods/#operation/queueDelete) | `contact_center:delete:queue:admin` |
| [Assign queue dispositions](/docs/api/rest/reference/contact-center/methods/#operation/assignQueueDispositions) | `contact_center:write:queue disposition:admin` |
| [Delete an attendee from a scheduled callback event](/docs/api/rest/reference/contact-center/methods/#operation/Deleteascheduledcallbackforanattendee) | `contact_center:delete:queue:admin` |
| [List queue dispositions](/docs/api/rest/reference/contact-center/methods/#operation/getQueueDispositions) | `contact_center:read:list_dispositions:admin` |
| [Batch delete queues](/docs/api/rest/reference/contact-center/methods/#operation/Batchdeletequeues) | `contact_center:delete:queue:admin` |
| [List queues](/docs/api/rest/reference/contact-center/methods/#operation/listQueues) | `contact_center:read:list_queues:admin` |
| [Update a queue's interrupt settings](/docs/api/rest/reference/contact-center/methods/#operation/updateQueueInterrupts) | `contact_center:update:queue:admin` |
| [Get a queue](/docs/api/rest/reference/contact-center/methods/#operation/getAQueue) | `contact_center:read:queue:admin` |
| [Unassign a queue disposition](/docs/api/rest/reference/contact-center/methods/#operation/deleteQueueDisposition) | `contact_center:delete:queue_disposition:admin` |
| [Assign queue teams](/docs/api/rest/reference/contact-center/methods/#operation/assignQueueTeams) | `contact_center:write:queue_team:admin` |
| [Unassign a queue team](/docs/api/rest/reference/contact-center/methods/#operation/deleteQueueTeam) | `contact_center:delete:queue_team:admin` |
| [Create a queue](/docs/api/rest/reference/contact-center/methods/#operation/queueCreate) | `contact_center:write:queue:admin` |
| [Delete a queue's interrupt menu configuration](/docs/api/rest/reference/contact-center/methods/#operation/deleteQueueInterruptMenu) | `contact_center:delete:queue:admin` |
| [Assign a queue menu-based interrupt](/docs/api/rest/reference/contact-center/methods/#operation/assignQueueMenuBasedInterrupt) | `contact_center:update:queue:admin` |
| [Unassign a queue supervisor](/docs/api/rest/reference/contact-center/methods/#operation/deleteQueueSupervisor) | `contact_center:delete:queue_supervisor:admin` |
| [Update a queue](/docs/api/rest/reference/contact-center/methods/#operation/queueUpdate) | `contact_center:update:queue:admin` |
| [Unassign a queue disposition set](/docs/api/rest/reference/contact-center/methods/#operation/deleteQueueDispositionSet) | `contact_center:delete:queue_disposition_set:admin` |
| [List queue templates](/docs/api/rest/reference/contact-center/methods/#operation/Listqueuetemplates) | `contact_center:read:queue:admin` |
| [Unassign multiple teams from a queue](/docs/api/rest/reference/contact-center/methods/#operation/batchDeleteQueueTeams) | `contact_center:delete:queue_team:admin` |
| [List queue disposition sets](/docs/api/rest/reference/contact-center/methods/#operation/getQueueDispositionSets) | `contact_center:read:list_disposition_sets:admin` |
| [Batch create queues with a template](/docs/api/rest/reference/contact-center/methods/#operation/Batchcreatequeueswithatemplate) | `contact_center:write:queue:admin` |
| [Get a queue's operating hours](/docs/api/rest/reference/contact-center/methods/#operation/getAQueueOperatingHours) | `contact_center:read:queue_operating_hours:admin` |
| [List queue agents](/docs/api/rest/reference/contact-center/methods/#operation/getQueueAgents) | `contact_center:read:list_queue_agents:admin` |
| [Schedule a callback on a queue](/docs/api/rest/reference/contact-center/methods/#operation/Scheduleacallbackonaqueue) | `contact_center:write:queue:admin` |
| [Assign queue supervisors](/docs/api/rest/reference/contact-center/methods/#operation/assignQueueSupervisors) | `contact_center:delete:queue_supervisor:admin` |
| [Assign queue disposition sets](/docs/api/rest/reference/contact-center/methods/#operation/assignQueueDispositionSets) | `contact_center:write:queue_disposition_set:admin` |
| [List queue supervisors](/docs/api/rest/reference/contact-center/methods/#operation/getQueueSupervisors) | `contact_center:delete:queue_supervisor:admin` |
| [List a queue's scheduled callback availability](/docs/api/rest/reference/contact-center/methods/#operation/Listqueuescheduledcallbacksavailability) | `contact_center:read:queue:admin` |
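
A scope's action segment does not always match the endpoint's verb: listing and assigning queue supervisors both map to a `delete` scope in this table. A minimal audit sketch that flags such rows for review. The verb-to-action mapping is an assumption drawn from the common cases, and `unexpected_rows` is a hypothetical helper.

```python
# Assumption: usual action segments for each leading verb, not a Zoom rule.
USUAL_ACTIONS = {
    "List": {"read"},
    "Get": {"read"},
    "Assign": {"write", "update"},
    "Update": {"update", "patch"},
    "Unassign": {"delete"},
}

# Rows copied from the Queues table (subset).
ROWS = [
    ("Assign queue agents", "contact_center:write:queue_agent:admin"),
    ("Update a queue's operating hours", "contact_center:patch:queue_operating_hours:admin"),
    ("Unassign a queue supervisor", "contact_center:delete:queue_supervisor:admin"),
    ("Assign queue supervisors", "contact_center:delete:queue_supervisor:admin"),
    ("List queue supervisors", "contact_center:delete:queue_supervisor:admin"),
]


def unexpected_rows(rows: list[tuple[str, str]]) -> list[str]:
    """Hypothetical helper: names whose scope action differs from the verb."""
    flagged = []
    for name, scope in rows:
        verb, action = name.split()[0], scope.split(":")[1]
        # Verbs missing from the mapping are skipped.
        if verb in USUAL_ACTIONS and action not in USUAL_ACTIONS[verb]:
            flagged.append(name)
    return flagged


print(unexpected_rows(ROWS))
# prints: ['Assign queue supervisors', 'List queue supervisors']
```

A flagged row is worth confirming on the linked endpoint page, since a read-only integration may end up requesting a `delete` scope.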

### Recordings

| API Endpoint | Granular Scopes |
|--------------|-----------------|
| [Delete engagement recordings](/docs/api/rest/reference/contact-center/methods/#operation/deleteEngagementRecordings) | `contact_center:delete:recording:admin` |
| [List a user's recordings](/docs/api/rest/reference/contact-center/methods/#operation/listUserRecordings) | `contact_center:read:list_recordings:admin`, `contact_center:read:list_recordings` |
| [Delete a recording](/docs/api/rest/reference/contact-center/methods/#operation/deleteRecording) | `contact_center:delete:recording:admin` |
| [List recordings](/docs/api/rest/reference/contact-center/methods/#operation/listRecordings) | `contact_center:read:list_recordings:admin` |
| [List engagement recordings](/docs/api/rest/reference/contact-center/methods/#operation/listEngagementRecordings) | `contact_center:read:list_recordings:admin` |
| [List queue recordings](/docs/api/rest/reference/contact-center/methods/#operation/listQueueRecordings) | `contact_center:read:list_recordings:admin`, `contact_center:read:list_recordings` |
| [Delete queue recordings](/docs/api/rest/reference/contact-center/methods/#operation/deleteQueueRecordings) | `contact_center:delete:recording:admin` |
| [Delete a user's recordings](/docs/api/rest/reference/contact-center/methods/#operation/deleteUserRecordings) | `contact_center:delete:recording:admin` |
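
Some rows list more than one scope. This minimal sketch checks a token against such rows, assuming the listed scopes are alternatives (any one is enough) and that granted scopes arrive as one space-delimited string, as in standard OAuth 2.0 token responses. The helper and constant names are hypothetical.

```python
# Scope sets copied from the Recordings table; constant names are hypothetical.
LIST_USER_RECORDINGS = {
    "contact_center:read:list_recordings:admin",
    "contact_center:read:list_recordings",
}
LIST_RECORDINGS = {"contact_center:read:list_recordings:admin"}


def has_any_scope(granted: str, accepted: set) -> bool:
    """Hypothetical helper: True if the token holds at least one accepted scope."""
    # Assumption: `granted` is space-delimited and any one accepted scope suffices.
    return not accepted.isdisjoint(granted.split())


granted = "contact_center:read:list_recordings"
print(has_any_scope(granted, LIST_USER_RECORDINGS))  # True
print(has_any_scope(granted, LIST_RECORDINGS))  # False
```

The match is exact on purpose, so the unsuffixed scope does not satisfy a row that lists only the `:admin` form.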

### Regions

| API Endpoint | Granular Scopes |
|--------------|-----------------|
| [List regions](/docs/api/rest/reference/contact-center/methods/#operation/ListRegions) | `contact_center:read:list_regions:admin` |
| [Update a region](/docs/api/rest/reference/contact-center/methods/#operation/UpdateARegion) | `contact_center:udpate:region:admin` |
| [Delete a region](/docs/api/rest/reference/contact-center/methods/#operation/DeleteARegion) | `contact_center:delete:region:admin` |
| [Assign users to a region](/docs/api/rest/reference/contact-center/methods/#operation/AssignUsersToARegion) | `contact_center:write:region_user:admin` |
| [Create a region](/docs/api/rest/reference/contact-center/methods/#operation/CreateARegion) | `contact_center:write:region:admin` |
| [Get a region](/docs/api/rest/reference/contact-center/methods/#operation/GetARegion) | `contact_center:read:region:admin` |
| [List a region's users](/docs/api/rest/reference/contact-center/methods/#operation/ListRegion'sUsers) | `contact_center:read:list_region_users:admin` |

### Reports V2 (CX Analytics)

| API Endpoint | Granular Scopes |
|--------------|-----------------|
| [List historical queue performance dataset data](/docs/api/rest/reference/contact-center/methods/#operation/Listhistoricalqueueperformancedatasetdata) | `contact_center:read:dataset_queue_performance:admin` |
| [List operation logs](/docs/api/rest/reference/contact-center/methods/#operation/listOperationLogs) | `contact_center:read:operation_logs:admin` |
| [List historical flow performance dataset data](/docs/api/rest/reference/contact-center/methods/#operation/Listhistoricalflowperformancedatasetdata) | `contact_center:read:dataset_flow_performance:admin` |
| [List historical disposition dataset data](/docs/api/rest/reference/contact-center/methods/#operation/Listhistoricaldispositiondatasetdata) | `contact_center:read:dataset_disposition:admin` |
| [List historical agent timecard dataset data](/docs/api/rest/reference/contact-center/methods/#operation/Listhistoricalagenttimecarddatasetdata) | `contact_center:read:dataset_agent_timecard:admin` |
| [List historical engagement dataset data](/docs/api/rest/reference/contact-center/methods/#operation/Listengagementdatasetdata) | `contact_center:read:dataset_engagement:admin` |
| [List historical Zoom Phone to Contact Center call journey data](/docs/api/rest/reference/contact-center/methods/#operation/ListhistoricalZoomphonetozcccalljourneydata) | `contact_center:read:call_journey_log:admin` |
| [List historical outbound dialer performance dataset data](/docs/api/rest/reference/contact-center/methods/#operation/Listhistoricaloutbounddialerperformancedatasetdata) | `contact_center:read:dataset_outbound_dialer_performance:admin` |
| [List historical engagement log data](/docs/api/rest/reference/contact-center/methods/#operation/Listhistoricalengagementlogs) | `contact_center:read:engagement_log:admin` |
| [List historical agent performance dataset data](/docs/api/rest/reference/contact-center/methods/#operation/Listhistoricalagentperformancedatasetdata) | `contact_center:read:dataset_agent_performance:admin` |

### Reports (Legacy Reports)

| API Endpoint | Granular Scopes |
|--------------|-----------------|
| [List historical queue's agents reports](/docs/api/rest/reference/contact-center/methods/#operation/listQueueAgentMetric) | `contact_center:read:agent_report:admin` |
| [List historical detail reports](/docs/api/rest/reference/contact-center/methods/#operation/listHistoricalDetailMetric) | `contact_center:read:engagement_report:admin` |
| [List agent leg reports](/docs/api/rest/reference/contact-center/methods/#operation/listAgentLegMetric) | `contact_center:read:agent_report:admin` |
| [List agent status history reports](/docs/api/rest/reference/contact-center/methods/#operation/listAgentStatusHistory) | `contact_center:read:agent_status_report:admin` |
| [List agent time sheet reports](/docs/api/rest/reference/contact-center/methods/#operation/listAgentTimeSheet) | `contact_center:read:agent_report:admin` |
| [List historical agent reports by queue](/docs/api/rest/reference/contact-center/methods/#operation/listQueueAgentsMetrics) | `contact_center:read:agent_report:admin` |
| [List historical queue reports](/docs/api/rest/reference/contact-center/methods/#operation/listHistoricalQueueMetric) | `contact_center:read:queue_report:admin` |

### Roles

| API Endpoint | Granular Scopes |
|--------------|-----------------|
| [Unassign a role](/docs/api/rest/reference/contact-center/methods/#operation/deleteRoleUser) | `contact_center:delete:role_user:admin` |
| [Create a role](/docs/api/rest/reference/contact-center/methods/#operation/createRole) | `contact_center:write:role:admin` |
| [Delete a role](/docs/api/rest/reference/contact-center/methods/#operation/deleteRole) | `contact_center:delete:role:admin` |
| [Get a role](/docs/api/rest/reference/contact-center/methods/#operation/getRole) | `contact_center:read:role:admin` |
| [Update a role](/docs/api/rest/reference/contact-center/methods/#operation/updateRole) | `contact_center:update:role:admin` |
| [Delete role privileges](/docs/api/rest/reference/contact-center/methods/#operation/Deleteroleprivileges) | `contact_center:delete:role:admin` |
| [List users of a role](/docs/api/rest/reference/contact-center/methods/#operation/getRoleUsers) | `contact_center:read:list_role_users:admin` |
| [List roles](/docs/api/rest/reference/contact-center/methods/#operation/listRoles) | `contact_center:read:list_roles:admin` |
| [Assign a role](/docs/api/rest/reference/contact-center/methods/#operation/assignRoleUsers) | `contact_center:write:role_user:admin` |
| [Duplicate a role](/docs/api/rest/reference/contact-center/methods/#operation/Duplicatearole) | `contact_center:write:role:admin` |

### Routing Profiles

| API Endpoint | Granular Scopes |
|--------------|-----------------|
| [Get a consumer routing profile](/docs/api/rest/reference/contact-center/methods/#operation/Getaconsumerroutingprofile) | `contact_center:read:consumer_routing_profile:admin` |
| [Update a consumer routing profile's details](/docs/api/rest/reference/contact-center/methods/#operation/Updateaconsumerroutingprofile'sdetails) | `contact_center:update:consumer_routing_profile:admin` |
| [List consumer routing profiles](/docs/api/rest/reference/contact-center/methods/#operation/Listconsumerroutingprofiles) | `contact_center:read:consumer_routing_profile:admin` |
| [Create a consumer routing profile](/docs/api/rest/reference/contact-center/methods/#operation/Createaconsumerroutingprofile) | `contact_center:write:consumer_routing_profile:admin` |
| [Get an agent routing profile](/docs/api/rest/reference/contact-center/methods/#operation/getAgentRoutingProfile) | `contact_center:read:agent_routing_profile:admin` |
| [List agent routing profiles](/docs/api/rest/reference/contact-center/methods/#operation/Listagentroutingprofiles) | `contact_center:read:agent_routing_profile:admin` |
| [Update an agent routing profile's details](/docs/api/rest/reference/contact-center/methods/#operation/Updateanagentroutingprofile'sdetails) | `contact_center:update:agent_routing_profile:admin` |
| [Delete a consumer routing profile](/docs/api/rest/reference/contact-center/methods/#operation/Deleteaconsumerroutingprofile) | `contact_center:delete:consumer_routing_profile:admin` |
| [Delete an agent routing profile](/docs/api/rest/reference/contact-center/methods/#operation/Deleteanagentroutingprofile) | `contact_center:delete:agent_routing_profile:admin` |
| [Create an agent routing profile](/docs/api/rest/reference/contact-center/methods/#operation/Createanagentroutingprofile) | `contact_center:write:agent_routing_profile:admin` |

### SMS

| API Endpoint | Granular Scopes |
|--------------|-----------------|
| [Send an SMS](/docs/api/rest/reference/contact-center/methods/#operation/contactCenterSMS) | `contact_center:write:sms:admin` |

### Skills

| API Endpoint | Granular Scopes |
|--------------|-----------------|
| [Get a skill category](/docs/api/rest/reference/contact-center/methods/#operation/getSkillCategory) | `contact_center:read:skill_category:admin` |
| [Create a skill](/docs/api/rest/reference/contact-center/methods/#operation/skillCreate) | `contact_center:write:skill:admin` |
| [Delete a skill](/docs/api/rest/reference/contact-center/methods/#operation/skillDelete) | `contact_center:delete:skill:admin` |
| [Update a skill](/docs/api/rest/reference/contact-center/methods/#operation/skillNameUpdate) | `contact_center:update:skill:admin` |
| [List users of a skill](/docs/api/rest/reference/contact-center/methods/#operation/listSkillUsers) | `contact_center:read:list_skill_users:admin` |
| [List skills](/docs/api/rest/reference/contact-center/methods/#operation/listSkills) | `contact_center:read:list_skills:admin` |
| [Create a skill category](/docs/api/rest/reference/contact-center/methods/#operation/SkillCategoryCreate) | `contact_center:write:skill_category:admin` |
| [Get a skill](/docs/api/rest/reference/contact-center/methods/#operation/getSkill) | `contact_center:read:skill:admin` |
| [Delete a skill category](/docs/api/rest/reference/contact-center/methods/#operation/SkillCategoryDelete) | `contact_center:delete:skill_category:admin` |
| [Update a skill category](/docs/api/rest/reference/contact-center/methods/#operation/SkillCategoryUpdate) | `contact_center:update:skill_category:admin` |
| [List skill categories](/docs/api/rest/reference/contact-center/methods/#operation/listSkillCategory) | `contact_center:read:list_skill_categories:admin` |

### Teams

| API Endpoint | Granular Scopes |
|--------------|-----------------|
| [Unassign team supervisors](/docs/api/rest/reference/contact-center/methods/#operation/unassignTeamSupervisors) | `contact_center:delete:team:admin` |
| [Get a team](/docs/api/rest/reference/contact-center/methods/#operation/getTeamDetail) | `contact_center:read:team:admin` |
| [List teams](/docs/api/rest/reference/contact-center/methods/#operation/listTeams) | `contact_center:read:team:admin` |
| [List a team's parent teams](/docs/api/rest/reference/contact-center/methods/#operation/getTeamParentTeams) | `contact_center:read:team:admin` |
| [List team agents](/docs/api/rest/reference/contact-center/methods/#operation/listTeamAgents) | `contact_center:read:team:admin` |
| [Create a team](/docs/api/rest/reference/contact-center/methods/#operation/CreateTeam) | `contact_center:write:team:admin` |
| [Move a team](/docs/api/rest/reference/contact-center/methods/#operation/moveTeam) | `contact_center:update:team:admin` |
| [Delete a team](/docs/api/rest/reference/contact-center/methods/#operation/deleteTeam) | `contact_center:delete:team:admin` |
| [List a team's child teams](/docs/api/rest/reference/contact-center/methods/#operation/getTeamChildTeams) | `contact_center:read:team:admin` |
| [Assign team agents](/docs/api/rest/reference/contact-center/methods/#operation/assignTeamAgents) | `contact_center:write:team:admin` |
| [Update a team](/docs/api/rest/reference/contact-center/methods/#operation/Updateateam) | `contact_center:update:team:admin` |
| [Assign team supervisors](/docs/api/rest/reference/contact-center/methods/#operation/assignTeamSupervisors) | `contact_center:write:team:admin` |
| [List team supervisors](/docs/api/rest/reference/contact-center/methods/#operation/listTeamSupervisors) | `contact_center:read:team:admin` |
| [Unassign team agents](/docs/api/rest/reference/contact-center/methods/#operation/unassignTeamAgents) | `contact_center:delete:team:admin` |
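
The Teams endpoints share just four scopes, so the scopes an app needs can be derived by deduplicating over the operations it calls. A minimal sketch using a subset of the operation IDs from the table links; the mapping and helper names are hypothetical.

```python
# Hypothetical mapping: operation ID -> scope, copied from a subset of the Teams table.
TEAM_SCOPES = {
    "listTeams": "contact_center:read:team:admin",
    "listTeamAgents": "contact_center:read:team:admin",
    "assignTeamAgents": "contact_center:write:team:admin",
    "moveTeam": "contact_center:update:team:admin",
    "unassignTeamAgents": "contact_center:delete:team:admin",
}


def scopes_for(operations):
    """Hypothetical helper: the distinct scopes these operations need, sorted."""
    return sorted({TEAM_SCOPES[op] for op in operations})


needed = scopes_for(["listTeams", "listTeamAgents", "assignTeamAgents"])
print(needed)
# ['contact_center:read:team:admin', 'contact_center:write:team:admin']
```

Unassigning agents or supervisors maps to the same `delete` scope as deleting a team, which matters when requesting least privilege.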

### Users

| API Endpoint | Granular Scopes |
|--------------|-----------------|
| [Batch update user status](/docs/api/rest/reference/contact-center/methods/#operation/Batchupdateuserstatus) | `contact_center:write:batch_users:admin` |
| [Create a user's profile](/docs/api/rest/reference/contact-center/methods/#operation/createUser) | `contact_center:write:user:admin` |
| [Update a user's status](/docs/api/rest/reference/contact-center/methods/#operation/Updateauser'sstatus) | `contact_center:update:user:admin` |
| [Batch create user profiles](/docs/api/rest/reference/contact-center/methods/#operation/BatchCreateUsers) | `contact_center:write:batch_users:admin` |
| [Batch delete user profiles](/docs/api/rest/reference/contact-center/methods/#operation/batchDeleteUsers) | `contact_center:delete:batch_users:admin` |
| [Get a user template](/docs/api/rest/reference/contact-center/methods/#operation/Getanusertemplate) | `contact_center:read:user_templates:admin` |
| [List user templates](/docs/api/rest/reference/contact-center/methods/#operation/ListUserTemplates) | `contact_center:read:user_templates:admin` |
| [Delete a user template](/docs/api/rest/reference/contact-center/methods/#operation/deleteAUserTemplate) | `contact_center:delete:user_templates:admin` |
| [Unassign user's skill](/docs/api/rest/reference/contact-center/methods/#operation/deleteASkill) | `contact_center:delete:user_skill:admin` |
| [List user's queues](/docs/api/rest/reference/contact-center/methods/#operation/listUserQueues) | `contact_center:read:list_user_queues:admin` |
| [Assign user's skills](/docs/api/rest/reference/contact-center/methods/#operation/assignSkills) | `contact_center:write:user_skill:admin` |
| [Update a user template](/docs/api/rest/reference/contact-center/methods/#operation/updateAUserTemplate) | `contact_center:update:user_templates:admin` |
| [List a user's skills](/docs/api/rest/reference/contact-center/methods/#operation/ListAUserSkills) | `contact_center:read:list_user_skills:admin` |
| [Create a user template](/docs/api/rest/reference/contact-center/methods/#operation/createAUserTemplate) | `contact_center:write:user_templates:admin` |
| [Update a user's profile](/docs/api/rest/reference/contact-center/methods/#operation/userUpdate) | `contact_center:update:user:admin` |
| [Delete a user's profile](/docs/api/rest/reference/contact-center/methods/#operation/userDelete) | `contact_center:delete:user:admin` |
| [Get a user's profile](/docs/api/rest/reference/contact-center/methods/#operation/userGet) | `contact_center:read:user:admin` |
| [Batch update user profiles](/docs/api/rest/reference/contact-center/methods/#operation/BatchUpdateUsers) | `contact_center:update:batch_users:admin` |
| [List users' profiles](/docs/api/rest/reference/contact-center/methods/#operation/users) | `contact_center:read:list_users:admin` |

### Variables

| API Endpoint | Granular Scopes |
|--------------|-----------------|
| [Delete a variable](/docs/api/rest/reference/contact-center/methods/#operation/variableDelete) | `contact_center:delete:variable:admin` |
| [List variables](/docs/api/rest/reference/contact-center/methods/#operation/variables) | `contact_center:read:list_variables:admin` |
| [List variable groups](/docs/api/rest/reference/contact-center/methods/#operation/listVariableGroups) | `contact_center:read:list_variable_groups:admin` |
| [Get a variable log](/docs/api/rest/reference/contact-center/methods/#operation/getVariableLog) | `contact_center:read:variable_log:admin` |
| [Get a variable group](/docs/api/rest/reference/contact-center/methods/#operation/getAVariableGroup) | `contact_center:read:variable_group:admin` |
| [List variable logs](/docs/api/rest/reference/contact-center/methods/#operation/listVariableLogs) | `contact_center:read:list_variable_logs:admin` |
| [Create a variable](/docs/api/rest/reference/contact-center/methods/#operation/createVariable) | `contact_center:write:variable:admin` |
| [Delete a variable group](/docs/api/rest/reference/contact-center/methods/#operation/DeleteGroup) | `contact_center:delete:variable_group:admin` |
| [Delete a variable log](/docs/api/rest/reference/contact-center/methods/#operation/deleteVariableLog) | `contact_center:delete:variable_log:admin` |
| [Update a variable group](/docs/api/rest/reference/contact-center/methods/#operation/updateVariableGroup) | `contact_center:update:variable_group:admin` |
| [Get a variable](/docs/api/rest/reference/contact-center/methods/#operation/variableGet) | `contact_center:read:variable:admin` |
| [Create a variable group](/docs/api/rest/reference/contact-center/methods/#operation/createVariableGroup) | `contact_center:write:variable_group:admin` |
| [Update a variable](/docs/api/rest/reference/contact-center/methods/#operation/variableUpdate) | `contact_center:update:variable:admin` |

## Docs


### File Management

| API Endpoint | Granular Scopes |
|--------------|-----------------|
| [Create a new file](/docs/api/rest/reference/Docs/methods/#operation/CreateDoc) | `docs:write:file`, `docs:write:file:admin` |
| [Modify metadata of a file](/docs/api/rest/reference/Docs/methods/#operation/ModifyMetadata) | `docs:update:file`, `docs:update:file:admin` |
| [Get metadata of a file](/docs/api/rest/reference/Docs/methods/#operation/QueryFileMetadata) | `docs:read:file`, `docs:read:file:admin` |
| [List all children of a file](/docs/api/rest/reference/Docs/methods/#operation/ListAllChildren) | `docs:read:list_children`, `docs:read:list_children:admin` |
| [Delete a file](/docs/api/rest/reference/Docs/methods/#operation/DeleteFile) | `docs:delete:file`, `docs:delete:file:admin` |

### File Uploads

| API Endpoint | Granular Scopes |
|--------------|-----------------|
| [Create a file upload for Docs import or attachments](/docs/api/rest/reference/Docs/methods/#operation/Uploadfilefordocsimportorattachments) | `docs:write:file_uploads`, `docs:write:file_uploads:admin` |

### Import

| API Endpoint | Granular Scopes |
|--------------|-----------------|
| [Get file import status](/docs/api/rest/reference/Docs/methods/#operation/Getdocsfileimportstatus) | `docs:read:import`, `docs:read:import:admin` |
| [Create a new file by import](/docs/api/rest/reference/Docs/methods/#operation/Createanewfilebyimport) | `docs:write:import`, `docs:write:import:admin` |
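
Importing a document appears to span the File Uploads and Import tables. A minimal sketch of the combined scope string, assuming the flow is upload, then import, then status check, and that scopes are joined with spaces as in standard OAuth 2.0. The helper and constant names are hypothetical.

```python
# Assumed order of steps: upload the file, start the import, check its status.
DOCS_IMPORT_SCOPES = (
    "docs:write:file_uploads",
    "docs:write:import",
    "docs:read:import",
)


def docs_import_scope_string(admin: bool = False) -> str:
    """Hypothetical helper: space-delimited scopes for the assumed import flow."""
    # Each of these three scopes has an `:admin` variant in the tables.
    suffix = ":admin" if admin else ""
    return " ".join(scope + suffix for scope in DOCS_IMPORT_SCOPES)


print(docs_import_scope_string())
# docs:write:file_uploads docs:write:import docs:read:import
```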

## Marketplace


### App

| API Endpoint | Granular Scopes |
|--------------|-----------------|
| [List apps](/docs/api/rest/reference/marketplace/methods/#operation/ListApps) | `marketplace:read:list_apps:admin` |
| [Get an app's user requests](/docs/api/rest/reference/marketplace/methods/#operation/getAppUserRequests) | `marketplace:read:app_request:admin` |
| [Update an app's request status](/docs/api/rest/reference/marketplace/methods/#operation/updateAppRequestStatus) | `marketplace:update:app_request:admin` |
| [Update an app's pre-approval setting](/docs/api/rest/reference/marketplace/methods/#operation/Updateapppreapprovalsetting) | `marketplace:write:app_pre_approve:admin` |
| [Generate a Zoom App deeplink](/docs/api/rest/reference/marketplace/methods/#operation/GenerateZoomAppDeeplink) | `marketplace:write:app_deeplink:admin` |
| [Get a user's custom field values](/docs/api/rest/reference/marketplace/methods/#operation/getCustomFieldValues) | `marketplace:read:custom_fields:admin`, `marketplace:read:custom_fields` |
| [Get API call logs](/docs/api/rest/reference/marketplace/methods/#operation/Getapicalllogs) | `marketplace:read:list_api_logs:admin` |
| [Send app notifications](/docs/api/rest/reference/marketplace/methods/#operation/Sendappnotifications) | `marketplace:write:notifications` |
| [Create apps](/docs/api/rest/reference/marketplace/methods/#operation/CreateApps) | `marketplace:write:app`, `marketplace:write:app:admin` |
| [Create apps](/docs/api/rest/reference/marketplace/ma/#operation/CreateApps) | `marketplace:write:app:master` |
| [Get app user entitlements](/docs/api/rest/reference/marketplace/methods/#operation/getAppUserEntitlementRequests) | `marketplace:read:list_user_entitlements`, `marketplace:read:list_user_entitlements:admin` |
| [Get a user's entitlements](/docs/api/rest/reference/marketplace/methods/#operation/getUserEntitlementRequests) | `marketplace:read:list_user_entitlements`, `marketplace:read:list_user_entitlements:admin` |
| [Get information about an app](/docs/api/rest/reference/marketplace/methods/#operation/getAppInfo) | `marketplace:read:app`, `marketplace:read:app:admin` |
| [Add app allow requests for users](/docs/api/rest/reference/marketplace/methods/#operation/AddAppAllowRequestsForUsers) | `marketplace:write:app_request:admin` |
| [Rotate client secret](/docs/api/rest/reference/marketplace/methods/#operation/RotateClientSecret) | `marketplace:update:client_secret` |
| [Get a user's app requests](/docs/api/rest/reference/marketplace/methods/#operation/getUserAppRequests) | `marketplace:read:list_user_app_requests:admin`, `marketplace:read:list_user_app_requests` |
| [Enable or disable user app subscription](/docs/api/rest/reference/marketplace/methods/#operation/Enable/Disableuserappsubscription) | `marketplace:write:app:admin` |
| [Delete an app](/docs/api/rest/reference/marketplace/methods/#operation/deleteApp) | `marketplace:write:app`, `marketplace:write:app:admin` |

### Manifest

| API Endpoint | Granular Scopes |
|--------------|-----------------|
| [Export an app manifest from an existing app](/docs/api/rest/reference/marketplace/methods/#operation/getAppManifest) | `marketplace:read:app`, `marketplace:read:app:admin` |
| [Update an app by manifest](/docs/api/rest/reference/marketplace/methods/#operation/updateAppByManifest) | `marketplace:write:app`, `marketplace:write:app:admin` |
| [Validate an app manifest](/docs/api/rest/reference/marketplace/methods/#operation/validatingManifest) | `marketplace:read:app`, `marketplace:read:app:admin` |

## QSS


### Dashboards

| API Endpoint | Granular Scopes |
|--------------|-----------------|
| [List meeting participants' QoS summary](/docs/api/rest/reference/qss/methods/#operation/dashboardMeetingParticipantsQOSSummary) | `dashboard:read:list_meeting_participants_qos:admin` |
| [List meeting participants' QoS summary](/docs/api/rest/reference/qss/ma/#operation/dashboardMeetingParticipantsQOSSummary) | `dashboard:read:list_meeting_participants_qos:master` |
| [List webinar participants' QoS summary](/docs/api/rest/reference/qss/methods/#operation/dashboardWebinarParticipantsQOSSummary) | `dashboard:read:list_webinar_participants_qos:admin` |
| [List webinar participants' QoS summary](/docs/api/rest/reference/qss/ma/#operation/dashboardWebinarParticipantsQOSSummary) | `dashboard:read:list_webinar_participants_qos:master` |
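
The repeated rows are not duplicates: the `/methods/` link pairs with the `:admin` scope and the `/ma/` link with the `:master` scope, under the same operation ID. A minimal sketch that parses a row into a lookup key, assuming rows keep this link and backtick layout; the pattern and helper names are hypothetical and the link text is shortened.

```python
import re

# Assumed layout: | [name](.../<section>/#operation/<id>) | `scope`, `scope` |
ROW = re.compile(
    r"^\| \[.+?\]\(\S*/(?P<section>methods|ma)/#operation/(?P<op>\S+)\)"
    r" \| (?P<scopes>.+) \|$"
)


def parse_row(row):
    """Hypothetical helper: return ((section, operation_id), [scopes])."""
    match = ROW.match(row)
    if match is None:
        raise ValueError(f"not an endpoint row: {row!r}")
    # Scopes are the backtick-quoted values in the second column.
    scopes = re.findall(r"`([^`]+)`", match["scopes"])
    return (match["section"], match["op"]), scopes


row = (
    "| [QoS summary](/docs/api/rest/reference/qss/ma/"
    "#operation/dashboardMeetingParticipantsQOSSummary)"
    " | `dashboard:read:list_meeting_participants_qos:master` |"
)
key, scopes = parse_row(row)
print(key)  # ('ma', 'dashboardMeetingParticipantsQOSSummary')
print(scopes)  # ['dashboard:read:list_meeting_participants_qos:master']
```

Keying on the section as well as the operation ID keeps the `/ma/` row from overwriting the `/methods/` row in a dictionary.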

## SCIM


### Group

| API Endpoint | Granular Scopes |
|--------------|-----------------|
| [Create a group](/docs/api/rest/reference/scim-api/methods/#operation/groupScim2Create) | `scim2:admin` |
| [List groups](/docs/api/rest/reference/scim-api/methods/#operation/groupSCIM2List) | `scim2:admin` |
| [Delete a group](/docs/api/rest/reference/scim-api/methods/#operation/groupSCIM2Delete) | `scim2:admin` |
| [Get a group](/docs/api/rest/reference/scim-api/methods/#operation/groupSCIM2Get) | `scim2:admin` |
| [Update a group](/docs/api/rest/reference/scim-api/methods/#operation/groupSCIM2Update) | `scim2:admin` |

### User

| API Endpoint | Granular Scopes |
|--------------|-----------------|
| [Deactivate a user](/docs/api/rest/reference/scim-api/methods/#operation/userADSCIM2Deactivate) | `scim2:admin` |
| [Delete a user](/docs/api/rest/reference/scim-api/methods/#operation/userSCIM2Delete) | `scim2:admin` |
| [Update a user](/docs/api/rest/reference/scim-api/methods/#operation/userSCIM2Update) | `scim2:admin` |
| [Get a user](/docs/api/rest/reference/scim-api/methods/#operation/userSCIM2Get) | `scim2:admin` |
| [Create a user](/docs/api/rest/reference/scim-api/methods/#operation/userScim2Create) | `scim2:admin` |
| [List users](/docs/api/rest/reference/scim-api/methods/#operation/userSCIM2List) | `scim2:admin` |
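
Every SCIM endpoint uses `scim2:admin`, which lacks the action and resource segments seen in the other tables. A minimal parser sketch that handles both shapes, assuming the pattern `product:action:resource[:level]` inferred from these tables. The field names and the `"user"` label for unsuffixed scopes are hypothetical.

```python
from typing import NamedTuple, Optional


class Scope(NamedTuple):
    """Hypothetical breakdown of a scope string."""
    product: str
    action: Optional[str]
    resource: Optional[str]
    level: str


def parse_scope(scope: str) -> Scope:
    parts = scope.split(":")
    # Assumption: no `admin` or `master` suffix means a user-level scope.
    level = parts.pop() if parts[-1] in ("admin", "master") else "user"
    if len(parts) == 3:  # product:action:resource
        return Scope(parts[0], parts[1], parts[2], level)
    if len(parts) == 1:  # product only, such as scim2:admin
        return Scope(parts[0], None, None, level)
    raise ValueError(f"unexpected scope shape: {scope}")


print(parse_scope("scim2:admin"))
# Scope(product='scim2', action=None, resource=None, level='admin')
print(parse_scope("docs:read:file"))
# Scope(product='docs', action='read', resource='file', level='user')
```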

## Tasks


### Assignee

| API Endpoint | Granular Scopes |
|--------------|-----------------|
| [Add assignees to a task](/docs/api/rest/reference/Tasks/methods/#operation/addTasksAssignees) | `tasks:write:assignees`, `tasks:write:assignees:admin` |
| [Get assignees of a task](/docs/api/rest/reference/Tasks/methods/#operation/GetAssigneesOfATask) | `tasks:read:assignees`, `tasks:read:assignees:admin` |
| [Remove an assignee from a task](/docs/api/rest/reference/Tasks/methods/#operation/removeTaskAssignee) | `tasks:delete:assignees`, `tasks:delete:assignees:admin` |

### Collaborator

| API Endpoint | Granular Scopes |
|--------------|-----------------|
| [Add collaborators to a task](/docs/api/rest/reference/Tasks/methods/#operation/addTasksCollaborators) | `tasks:write:collaborators`, `tasks:write:collaborators:admin` |
| [Remove a collaborator from a task](/docs/api/rest/reference/Tasks/methods/#operation/removeTaskCollaborator) | `tasks:delete:collaborator:admin`, `tasks:delete:collaborator` |
| [Get collaborators of a task](/docs/api/rest/reference/Tasks/methods/#operation/Getcollaboratorsofatask) | `tasks:read:list_collaborators`, `tasks:read:list_collaborators:admin` |

### Comment

| API Endpoint | Granular Scopes |
|--------------|-----------------|
| [Delete a task's comment](/docs/api/rest/reference/Tasks/methods/#operation/DeleteTaskComment) | `tasks:delete:comment:admin`, `tasks:delete:comment` |
| [Get a task's comments](/docs/api/rest/reference/Tasks/methods/#operation/GetAV1TasksComment) | `tasks:read:comments`, `tasks:read:comments:admin` |
| [Add a comment to a task](/docs/api/rest/reference/Tasks/methods/#operation/addComment) | `tasks:write:comment:admin`, `tasks:write:comment` |

### Tasks

| API Endpoint | Granular Scopes |
|--------------|-----------------|
| [Update task fields](/docs/api/rest/reference/Tasks/methods/#operation/updateTask) | `tasks:update:task`, `tasks:update:task:admin` |
| [Delete a task](/docs/api/rest/reference/Tasks/methods/#operation/deleteTask) | `tasks:delete:task:admin`, `tasks:delete:task` |
| [Create a new task](/docs/api/rest/reference/Tasks/methods/#operation/createTask) | `tasks:write:task` |
| [Get task details](/docs/api/rest/reference/Tasks/methods/#operation/getTaskDetail) | `tasks:read:task`, `tasks:read:task:admin` |
| [List tasks](/docs/api/rest/reference/Tasks/methods/#operation/getMyTasks) | `tasks:read:list_tasks:admin`, `tasks:read:list_tasks` |
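
The order of scopes within a row varies, and `createTask` lists no `:admin` variant, so selecting by position is unreliable. A minimal sketch that selects by suffix instead, assuming the `:admin` suffix alone distinguishes the two variants; the mapping and helper names are hypothetical.

```python
from typing import Optional

# Hypothetical mapping copied from the Tasks table, with row order preserved.
TASK_SCOPES = {
    "updateTask": ["tasks:update:task", "tasks:update:task:admin"],
    "deleteTask": ["tasks:delete:task:admin", "tasks:delete:task"],
    "createTask": ["tasks:write:task"],
}


def pick_scope(operation: str, admin: bool) -> Optional[str]:
    """Hypothetical helper: the requested variant, or None if it is not listed."""
    # Assumption: the `:admin` suffix is what separates the two variants.
    return next(
        (s for s in TASK_SCOPES[operation] if s.endswith(":admin") == admin),
        None,
    )


print(pick_scope("deleteTask", admin=False))  # tasks:delete:task
print(pick_scope("createTask", admin=True))  # None
```

Returning `None` exposes the gap instead of constructing a scope name the table does not list.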

## Team Chat


### Chat Channel Mention Group

| API Endpoint | Granular Scopes |
|--------------|-----------------|
| [Add channel members to a mention group](/docs/api/rest/reference/chat/methods/#operation/addAChannelMembersToMentionGroup) | `team_chat:update:mention_group`, `team_chat:update:mention_group:admin` |
| [List channel mention groups](/docs/api/rest/reference/chat/methods/#operation/getChannelMentionGroup) | `team_chat:read:mention_group`, `team_chat:read:mention_group:admin` |
| [Remove channel mention group members](/docs/api/rest/reference/chat/methods/#operation/removeChannelMentionGroupMembers) | `team_chat:update:mention_group`, `team_chat:update:mention_group:admin` |
| [Update a channel mention group's information](/docs/api/rest/reference/chat/methods/#operation/updateChannelMentionGroup) | `team_chat:update:mention_group`, `team_chat:update:mention_group:admin` |
| [Create a channel mention group](/docs/api/rest/reference/chat/methods/#operation/createChannelMentionGroup) | `team_chat:write:mention_group:admin`, `team_chat:write:mention_group` |
| [Delete a channel mention group](/docs/api/rest/reference/chat/methods/#operation/deleteAChannelMentionGroup) | `team_chat:delete:mention_group`, `team_chat:delete:mention_group:admin` |
| [List the members of a mention group](/docs/api/rest/reference/chat/methods/#operation/listTheMembersOfMentionGroup) | `team_chat:read:mention_group`, `team_chat:read:mention_group:admin` |

### Chat Channels

| API Endpoint | Granular Scopes |
|--------------|-----------------|
| [List channel members](/docs/api/rest/reference/chat/methods/#operation/listUserLevelChannelMembers) | `team_chat:read:list_members`, `team_chat:read:list_members:admin` |
| [Create a channel](/docs/api/rest/reference/chat/methods/#operation/createChannel) | `team_chat:write:user_channel`, `team_chat:write:user_channel:admin` |
| [List channel members (Groups)](/docs/api/rest/reference/chat/methods/#operation/listChannelMembersGroups) | `team_chat:read:list_groups:admin` |
| [Update a channel](/docs/api/rest/reference/chat/methods/#operation/updateUserLevelChannel) | `team_chat:update:channel`, `team_chat:update:channel:admin` |
| [Remove a member (group)](/docs/api/rest/reference/chat/methods/#operation/removeAMemberGroup) | `team_chat:delete:group:admin` |
| [Remove a member](/docs/api/rest/reference/chat/methods/#operation/removeAUserLevelChannelMember) | `team_chat:delete:member`, `team_chat:delete:member:admin` |
| [List channel activity logs](/docs/api/rest/reference/chat/methods/#operation/listAllChannelActivityLogs) | `team_chat:read:list_channel_activity_logs:admin` |
| [Leave a channel](/docs/api/rest/reference/chat/methods/#operation/leaveChannel) | `team_chat:delete:member`, `team_chat:delete:member:admin` |
| [Perform operations on channels](/docs/api/rest/reference/chat/methods/#operation/PerformOperationsOnChannels) | `team_chat:update:archive_channels`, `team_chat:update:archive_channels:admin` |
| [List a user's channels](/docs/api/rest/reference/chat/methods/#operation/getChannels) | `team_chat:read:list_user_channels`, `team_chat:read:list_user_channels:admin` |
| [Invite channel members (Groups)](/docs/api/rest/reference/chat/methods/#operation/inviteChannelMembersGroups) | `team_chat:write:groups:admin` |
| [Join a channel](/docs/api/rest/reference/chat/methods/#operation/joinChannel) | `team_chat:write:member` |
| [Invite channel members](/docs/api/rest/reference/chat/methods/#operation/InviteUserLevelChannelMembers) | `team_chat:write:members`, `team_chat:write:members:admin` |
| [Get a channel](/docs/api/rest/reference/chat/methods/#operation/getUserLevelChannel) | `team_chat:read:channel`, `team_chat:read:channel:admin` |
| [Delete a channel](/docs/api/rest/reference/chat/methods/#operation/deleteUserLevelChannel) | `team_chat:delete:channel`, `team_chat:delete:channel:admin` |
| [Batch remove members from a channel](/docs/api/rest/reference/chat/methods/#operation/batchRemoveChannelMembers) | `team_chat:delete:batch_members`, `team_chat:delete:batch_members:admin` |

### Chat Channels (Account-level)

| API Endpoint | Granular Scopes |
|--------------|-----------------|
| [List channel administrators](/docs/api/rest/reference/chat/methods/#operation/listChannelAdministrators) | `team_chat:read:list_administrators:admin` |
| [Get a channel](/docs/api/rest/reference/chat/methods/#operation/getChannel) | `team_chat:read:user_channel`, `team_chat:read:user_channel:admin` |
| [Invite channel members](/docs/api/rest/reference/chat/methods/#operation/inviteChannelMembers) | `team_chat:write:members`, `team_chat:write:members:admin` |
| [Batch demote channel administrators](/docs/api/rest/reference/chat/methods/#operation/batchDemoteChannelAdministrators) | `team_chat:delete:batch_administrators:admin` |
| [Search a user's or account's channels](/docs/api/rest/reference/chat/methods/#operation/searchChannels) | `team_chat:write:search_channels`, `team_chat:write:search_channels:admin` |
| [Promote channel members to administrators](/docs/api/rest/reference/chat/methods/#operation/promoteChannelMembersAsAdmin) | `team_chat:write:administrator:admin` |
| [Remove a member](/docs/api/rest/reference/chat/methods/#operation/removeAChannelMember) | `team_chat:delete:member:admin` |
| [Batch delete channels](/docs/api/rest/reference/chat/methods/#operation/batchDeleteChannelsAccountLevel) | `team_chat:delete:channels`, `team_chat:delete:channels:admin` |
| [List channel members](/docs/api/rest/reference/chat/methods/#operation/listChannelMembers) | `team_chat:read:list_members`, `team_chat:read:list_members:admin` |
| [Delete a channel](/docs/api/rest/reference/chat/methods/#operation/deleteChannel) | `team_chat:delete:user_channel`, `team_chat:delete:user_channel:admin` |
| [Update retention policy of a channel](/docs/api/rest/reference/chat/methods/#operation/updateChannelRetention) | `team_chat:update:retention:admin` |
| [Get retention policy of a channel](/docs/api/rest/reference/chat/methods/#operation/getChannelRetention) | `team_chat:read:retention:admin` |
| [List channel activity logs](/docs/api/rest/reference/chat/methods/#operation/listChannelActivityLogs) | `team_chat:read:list_channel_activity_logs:admin` |
| [List an account's public channels](/docs/api/rest/reference/chat/methods/#operation/getAccountChannels) | `team_chat:read:list_channels:admin` |
| [Update a channel](/docs/api/rest/reference/chat/methods/#operation/updateChannel) | `team_chat:update:user_channel`, `team_chat:update:user_channel:admin` |
| [Batch remove members from a user's channel](/docs/api/rest/reference/chat/methods/#operation/batchRemoveUserChannelMembers) | `team_chat:delete:member:admin` |
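
"Get a channel" and "Delete a channel" each appear in both channel tables with different scopes, so the operation ID in the link is a safer lookup key than the endpoint title. This sketch assumes that holding any one of the scopes listed in a row is enough to call that endpoint. `REQUIRED_SCOPES` and `can_call` are hypothetical names.

```python
# Hypothetical lookup table; operation IDs and scopes are copied from the rows.
REQUIRED_SCOPES = {
    "getUserLevelChannel": {"team_chat:read:channel", "team_chat:read:channel:admin"},
    "getChannel": {"team_chat:read:user_channel", "team_chat:read:user_channel:admin"},
    "deleteUserLevelChannel": {"team_chat:delete:channel", "team_chat:delete:channel:admin"},
    "deleteChannel": {"team_chat:delete:user_channel", "team_chat:delete:user_channel:admin"},
}


def can_call(operation_id, granted):
    """Hypothetical helper: True if any listed scope was granted."""
    # Assumption: the scopes in one row are alternatives, not a combined requirement.
    return not REQUIRED_SCOPES[operation_id].isdisjoint(granted)


granted = {"team_chat:read:channel"}
user_level_ok = can_call("getUserLevelChannel", granted)  # True
account_level_ok = can_call("getChannel", granted)        # False
```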

### Chat Emoji

| API Endpoint | Granular Scopes |
|--------------|-----------------|
| [Add a custom emoji](/docs/api/rest/reference/chat/methods/#operation/addACustomEmoji) | `team_chat:write:custom_emoji`, `team_chat:write:custom_emoji:admin` |
| [Delete a custom emoji](/docs/api/rest/reference/chat/methods/#operation/DeleteCustomEmoji) | `team_chat:delete:custom_emoji`, `team_chat:delete:custom_emoji:admin` |
| [List custom emojis](/docs/api/rest/reference/chat/methods/#operation/listCustomEmojis) | `team_chat:read:list_custom_emojis`, `team_chat:read:list_custom_emojis:admin` |

### Chat Files

| API Endpoint | Granular Scopes |
|--------------|-----------------|
| [Send a chat file](/docs/api/rest/reference/chat/methods/#operation/sendChatFile) | `team_chat:write:message_files`, `team_chat:write:message_files:admin` |
| [Get file info](/docs/api/rest/reference/chat/methods/#operation/getFileInfo) | `team_chat:read:file`, `team_chat:read:file:admin` |
| [Upload a chat file](/docs/api/rest/reference/chat/methods/#operation/uploadAChatFile) | `team_chat:write:files`, `team_chat:write:files:admin` |
| [Delete a chat file](/docs/api/rest/reference/chat/methods/#operation/deleteChatFile) | `team_chat:delete:file`, `team_chat:delete:file:admin` |

### Chat Messages

| API Endpoint | Granular Scopes |
|--------------|-----------------|
| [Get a message](/docs/api/rest/reference/chat/methods/#operation/getChatMessage) | `team_chat:read:user_message`, `team_chat:read:user_message:admin` |
| [Delete a scheduled message](/docs/api/rest/reference/chat/methods/#operation/deleteScheduleMessage) | `team_chat:delete:scheduled_message` |
| [List pinned history messages of channel](/docs/api/rest/reference/chat/methods/#operation/listChannelPinnedMessages) | `team_chat:read:list_pinned_messages` |
| [React to a chat message](/docs/api/rest/reference/chat/methods/#operation/reactMessage) | `team_chat:update:message_emoji`, `team_chat:update:message_emoji:admin` |
| [Delete a message](/docs/api/rest/reference/chat/methods/#operation/deleteChatMessage) | `team_chat:delete:user_message`, `team_chat:delete:user_message:admin` |
| [Perform operations on the message of channel](/docs/api/rest/reference/chat/methods/#operation/PerformMessageOfChannel) | `team_chat:update:pin_message` |
| [Update a message](/docs/api/rest/reference/chat/methods/#operation/editMessage) | `team_chat:update:user_message`, `team_chat:update:user_message:admin` |
| [List a user's chat messages](/docs/api/rest/reference/chat/methods/#operation/getChatMessages) | `team_chat:read:list_user_messages`, `team_chat:read:list_user_messages:admin` |
| [Get a forwarded message](/docs/api/rest/reference/chat/methods/#operation/getForwardedMessage) | `team_chat:read:user_message`, `team_chat:read:user_message:admin` |
| [Add or remove a bookmark](/docs/api/rest/reference/chat/methods/#operation/addOrRemoveABookmark) | `team_chat:update:bookmark` |
| [List scheduled messages](/docs/api/rest/reference/chat/methods/#operation/listScheduledMessages) | `team_chat:read:list_scheduled_messages` |
| [Send a chat message](/docs/api/rest/reference/chat/methods/#operation/sendaChatMessage) | `team_chat:write:user_message`, `team_chat:write:user_message:admin` |
| [List bookmarks](/docs/api/rest/reference/chat/methods/#operation/fetchBookmarks) | `team_chat:read:list_bookmarks` |
| [Mark a message as read or unread](/docs/api/rest/reference/chat/methods/#operation/markMessage) | `team_chat:update:message_status`, `team_chat:update:message_status:admin` |
| [Retrieve a thread](/docs/api/rest/reference/chat/methods/#operation/retrieveThread) | `team_chat:read:thread_message`, `team_chat:read:thread_message:admin` |
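
Several message endpoints, such as bookmarks and scheduled messages, list no `:admin` variant. This sketch picks one scope per operation for a chosen level and reports the operations that have no match, assuming an app wants a single level throughout. `MESSAGE_SCOPES` and `plan_scopes` are hypothetical names.

```python
# Hypothetical lookup table; values are copied from the Chat Messages rows.
MESSAGE_SCOPES = {
    "sendaChatMessage": ["team_chat:write:user_message", "team_chat:write:user_message:admin"],
    "getChatMessage": ["team_chat:read:user_message", "team_chat:read:user_message:admin"],
    "getForwardedMessage": ["team_chat:read:user_message", "team_chat:read:user_message:admin"],
    "fetchBookmarks": ["team_chat:read:list_bookmarks"],
}


def plan_scopes(operation_ids, admin):
    """Hypothetical helper: return (scopes to request, unsupported operations)."""
    scopes, unsupported = set(), []
    for op in operation_ids:
        # Assumption: the ":admin" suffix alone separates the two levels here.
        matches = [s for s in MESSAGE_SCOPES[op] if s.endswith(":admin") == admin]
        if matches:
            scopes.add(matches[0])  # the set removes scopes shared by operations
        else:
            unsupported.append(op)
    return sorted(scopes), unsupported


admin_scopes, admin_gaps = plan_scopes(MESSAGE_SCOPES, admin=True)
```

Here `getChatMessage` and `getForwardedMessage` collapse to one scope, and `fetchBookmarks` ends up in `admin_gaps`.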

### Chat Migration

| API Endpoint | Granular Scopes |
|--------------|-----------------|
| [Get migrated Zoom channel IDs](/docs/api/rest/reference/chat/methods/#operation/getMigrationChannelsMapping) | `team_chat:read:migrated_channels:admin` |
| [Migrate channel members](/docs/api/rest/reference/chat/methods/#operation/MigrateChannelMembers) | `team_chat:write:migrate_channel_members:admin` |
| [Get migrated Zoom user IDs](/docs/api/rest/reference/chat/methods/#operation/getMigrationUsersMapping) | `team_chat:read:migrated_users:admin` |
| [Migrate chat messages](/docs/api/rest/reference/chat/methods/#operation/MigrateChatMessages) | `team_chat:write:migrate_chat_messages:admin` |
| [Migrate a chat channel](/docs/api/rest/reference/chat/methods/#operation/MigrateAChatChannel) | `team_chat:write:migrate_a_chat_channel:admin` |
| [Migrate chat message reactions](/docs/api/rest/reference/chat/methods/#operation/MigrateChatMessageReactions) | `team_chat:write:migrate_chat_message_reactions:admin` |

### Chat Reminder

| API Endpoint | Granular Scopes |
|--------------|-----------------|
| [List reminders](/docs/api/rest/reference/chat/methods/#operation/listReminders) | `team_chat:read:list_reminders` |
| [Create a reminder message](/docs/api/rest/reference/chat/methods/#operation/createReminderForMessage) | `team_chat:write:reminder` |
| [Delete a reminder for a message](/docs/api/rest/reference/chat/methods/#operation/deleteReminderForMessage) | `team_chat:delete:reminder` |

### Chat Sessions

| API Endpoint | Granular Scopes |
|--------------|-----------------|
| [Star or unstar a channel or contact user](/docs/api/rest/reference/chat/methods/#operation/starUnstarChannelContact) | `team_chat:update:chat_control`, `team_chat:update:chat_control:admin` |
| [List a user's chat sessions](/docs/api/rest/reference/chat/methods/#operation/getChatSessions) | `team_chat:read:list_user_sessions`, `team_chat:read:list_user_sessions:admin` |

### Contacts

| API Endpoint | Granular Scopes |
|--------------|-----------------|
| [Get a user's contact details](/docs/api/rest/reference/chat/methods/#operation/getUserContact) | `team_chat:read:contact` |
| [Search company contacts](/docs/api/rest/reference/chat/methods/#operation/searchCompanyContacts) | `contact:read:list_contacts`, `contact:read:list_contacts:admin` |
| [List a user's contacts](/docs/api/rest/reference/chat/methods/#operation/getUserContacts) | `team_chat:read:list_contacts` |

### IM Groups

| API Endpoint | Granular Scopes |
|--------------|-----------------|
| [Update an IM directory group](/docs/api/rest/reference/chat/methods/#operation/imGroupUpdate) | `contact_group:update:group:admin` |
| [Update an IM directory group](/docs/api/rest/reference/chat/ma/#operation/imGroupUpdate) | `contact_group:update:group:master` |
| [Add IM directory group members](/docs/api/rest/reference/chat/methods/#operation/imGroupMembersCreate) | `contact_group:write:member:admin` |
| [Add IM directory group members](/docs/api/rest/reference/chat/ma/#operation/imGroupMembersCreate) | `contact_group:write:member:master` |
| [List IM directory groups](/docs/api/rest/reference/chat/methods/#operation/imGroups) | `contact_group:read:list_groups:admin` |
| [List IM directory groups](/docs/api/rest/reference/chat/ma/#operation/imGroups) | `contact_group:read:list_groups:master` |
| [Delete an IM directory group](/docs/api/rest/reference/chat/methods/#operation/imGroupDelete) | `contact_group:delete:group:admin` |
| [Delete an IM directory group](/docs/api/rest/reference/chat/ma/#operation/imGroupDelete) | `contact_group:delete:group:master` |
| [Retrieve an IM directory group](/docs/api/rest/reference/chat/methods/#operation/imGroup) | `contact_group:read:group:admin` |
| [Retrieve an IM directory group](/docs/api/rest/reference/chat/ma/#operation/imGroup) | `contact_group:read:group:master` |
| [Delete an IM directory group member](/docs/api/rest/reference/chat/methods/#operation/imGroupMembersDelete) | `contact_group:delete:member:admin` |
| [Delete an IM directory group member](/docs/api/rest/reference/chat/ma/#operation/imGroupMembersDelete) | `contact_group:delete:member:master` |
| [Create an IM directory group](/docs/api/rest/reference/chat/methods/#operation/imGroupCreate) | `contact_group:write:group:admin` |
| [Create an IM directory group](/docs/api/rest/reference/chat/ma/#operation/imGroupCreate) | `contact_group:write:group:master` |
| [List IM directory group members](/docs/api/rest/reference/chat/methods/#operation/imGroupMembers) | `contact_group:read:list_members:admin` |
| [List IM directory group members](/docs/api/rest/reference/chat/ma/#operation/imGroupMembers) | `contact_group:read:list_members:master` |
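
Each IM Groups endpoint is listed twice: the `/methods/` link pairs with an `:admin` scope and the `/ma/` link pairs with a `:master` scope. This sketch encodes that pairing for this table only, since other tables (for example, Accounts) do not always follow it. `SUFFIX_BY_SECTION` and `im_group_scope` are hypothetical names.

```python
# Hypothetical mapping from the docs path segment to the scope suffix.
# Assumption: valid for the IM Groups rows only.
SUFFIX_BY_SECTION = {"methods": "admin", "ma": "master"}


def im_group_scope(action, resource, doc_path):
    """Hypothetical helper: build the scope matching a reference link."""
    # Drop the "#operation/..." fragment, then take the last path segment.
    section = doc_path.split("#")[0].rstrip("/").split("/")[-1]
    return f"contact_group:{action}:{resource}:{SUFFIX_BY_SECTION[section]}"


master_scope = im_group_scope(
    "read", "list_groups", "/docs/api/rest/reference/chat/ma/#operation/imGroups"
)  # "contact_group:read:list_groups:master"
```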

### Invitations

| API Endpoint | Granular Scopes |
|--------------|-----------------|
| [Send a new contact invitation](/docs/api/rest/reference/chat/methods/#operation/sendNewContactInvitation) | `team_chat:write:contact_information:admin`, `team_chat:write:contact_information` |

### Legal Hold

| API Endpoint | Granular Scopes |
|--------------|-----------------|
| [Add a legal hold matter](/docs/api/rest/reference/chat/methods/#operation/addLegalHoldMatter) | `team_chat:write:legal_hold_matter:admin` |
| [Download legal hold files for a given matter](/docs/api/rest/reference/chat/methods/#operation/downloadLegalHoldFiles) | `team_chat:read:legal_hold_matter_file:admin` |
| [List legal hold files for a given matter](/docs/api/rest/reference/chat/methods/#operation/listLegalHoldFiles) | `team_chat:read:list_legal_hold_matter_files:admin` |
| [Update a legal hold matter](/docs/api/rest/reference/chat/methods/#operation/updateLegalHoldMatter) | `team_chat:update:legal_hold_matter:admin` |
| [List legal hold matters](/docs/api/rest/reference/chat/methods/#operation/listLegalHoldMatters) | `team_chat:read:list_legal_hold_matters:admin` |
| [Delete legal hold matters](/docs/api/rest/reference/chat/methods/#operation/deleteLegalHoldMatters) | `team_chat:delete:legal_hold_matter:admin` |

### Reports

| API Endpoint | Granular Scopes |
|--------------|-----------------|
| [Get chat session reports](/docs/api/rest/reference/chat/methods/#operation/reportChatSessions) | `report:read:list_chat_sessions:admin` |
| [Get chat message reports](/docs/api/rest/reference/chat/methods/#operation/reportChatMessages) | `report:read:chat_session:admin` |
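
Not every endpoint under the `chat` reference uses the `team_chat` prefix: the tables also list `contact`, `contact_group`, and `report` scopes. This sketch groups a scope list by prefix so those outliers are easy to spot, assuming the text before the first colon identifies the scope family. `group_by_prefix` is a hypothetical name.

```python
from collections import defaultdict


def group_by_prefix(scopes):
    """Hypothetical helper: bucket scopes by the text before the first colon."""
    groups = defaultdict(list)
    for scope in scopes:
        # Assumption: the first segment names the scope family.
        groups[scope.split(":", 1)[0]].append(scope)
    return dict(groups)


grouped = group_by_prefix([
    "team_chat:read:list_contacts",
    "contact:read:list_contacts",
    "contact_group:read:group:admin",
    "report:read:list_chat_sessions:admin",
    "report:read:chat_session:admin",
])
```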

### Shared Spaces

| API Endpoint | Granular Scopes |
|--------------|-----------------|
| [Remove members from a shared space](/docs/api/rest/reference/chat/methods/#operation/deleteSpaceMembers) | `team_chat:delete:shared_space_members`, `team_chat:delete:shared_space_members:admin` |
| [List shared spaces](/docs/api/rest/reference/chat/methods/#operation/listSharedSpaces) | `team_chat:read:list_shared_spaces`, `team_chat:read:list_shared_spaces:admin` |
| [List shared space members](/docs/api/rest/reference/chat/methods/#operation/listSharedSpaceMembers) | `team_chat:read:list_shared_space_members`, `team_chat:read:list_shared_space_members:admin` |
| [Delete a shared space](/docs/api/rest/reference/chat/methods/#operation/deleteSpace) | `team_chat:delete:shared_space`, `team_chat:delete:shared_space:admin` |
| [Get a shared space](/docs/api/rest/reference/chat/methods/#operation/getASharedSpace) | `team_chat:read:shared_space`, `team_chat:read:shared_space:admin` |
| [Update shared space settings](/docs/api/rest/reference/chat/methods/#operation/updateSharedSpaceSettings) | `team_chat:update:shared_space`, `team_chat:update:shared_space:admin` |
| [Promote shared space members to administrators](/docs/api/rest/reference/chat/methods/#operation/promoteSpaceMembers) | `team_chat:write:shared_space_administrators`, `team_chat:write:shared_space_administrators:admin` |
| [List shared space channels](/docs/api/rest/reference/chat/methods/#operation/listSharedSpaceChannels) | `team_chat:read:list_shared_space_channels`, `team_chat:read:list_shared_space_channels:admin` |
| [Add members to a shared space](/docs/api/rest/reference/chat/methods/#operation/addSpaceMembers) | `team_chat:write:shared_space_members`, `team_chat:write:shared_space_members:admin` |
| [Demote shared space administrators to members](/docs/api/rest/reference/chat/methods/#operation/demoteSpaceAdmins) | `team_chat:delete:shared_space_administrators`, `team_chat:delete:shared_space_administrators:admin` |
| [Create a shared space](/docs/api/rest/reference/chat/methods/#operation/createSpace) | `team_chat:write:shared_space`, `team_chat:write:shared_space:admin` |
| [Move shared space channels](/docs/api/rest/reference/chat/methods/#operation/updateSharedSpaceChannels) | `team_chat:update:shared_space_channels` |
| [Transfer shared space ownership](/docs/api/rest/reference/chat/methods/#operation/transferSpaceOwner) | `team_chat:update:shared_space_owner`, `team_chat:update:shared_space_owner:admin` |
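
Because the rows share one layout, they can be loaded into a lookup table instead of being copied by hand. This sketch extracts the operation ID and scopes from a row, assuming each row holds one link ending in `#operation/<id>` followed by backticked scopes. `parse_row` is a hypothetical name.

```python
import re

# Assumption: one "#operation/<id>" link per row, scopes wrapped in backticks.
OPERATION_RE = re.compile(r"#operation/([^)]+)\)")
SCOPE_RE = re.compile(r"`([^`]+)`")


def parse_row(row):
    """Hypothetical helper: return (operation_id, scopes), or None for other lines."""
    match = OPERATION_RE.search(row)
    if match is None:
        return None  # header, separator, or blank line
    return match.group(1), SCOPE_RE.findall(row)


row = (
    "| [Move shared space channels]"
    "(/docs/api/rest/reference/chat/methods/#operation/updateSharedSpaceChannels)"
    " | `team_chat:update:shared_space_channels` |"
)
parsed = parse_row(row)
```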

## Whiteboard


### Archiving

| API Endpoint | Granular Scopes |
|--------------|-----------------|
| [List whiteboard sessions](/docs/api/rest/reference/Whiteboard/methods/#operation/Createwhiteboardsarchivefiles) | `whiteboard:read:list_sessions`, `whiteboard:read:list_sessions:admin` |
| [Download a whiteboard activity file](/docs/api/rest/reference/Whiteboard/methods/#operation/Downloadwhiteboardsactivityfile) | `whiteboard:read:archived_file`, `whiteboard:read:archived_file:admin` |
| [List whiteboard session activities](/docs/api/rest/reference/Whiteboard/methods/#operation/Listwhiteboardsessionsarchivedfiles) | `whiteboard:read:session`, `whiteboard:read:session:admin` |

### Collaborator

| API Endpoint | Granular Scopes |
|--------------|-----------------|
| [Share a whiteboard with new users or Team Chat channels](/docs/api/rest/reference/Whiteboard/methods/#operation/AddAWhiteboardCollaborator) | `whiteboard:write:collaborator:admin` |
| [Update whiteboard collaborators](/docs/api/rest/reference/Whiteboard/methods/#operation/UpdateAWhiteboardCollaborator) | `whiteboard:update:collaborator:admin` |
| [Get collaborators of a whiteboard](/docs/api/rest/reference/Whiteboard/methods/#operation/GetAWhiteboardCollaborator) | `whiteboard:read:list_collaborators:admin` |
| [Remove a collaborator from a whiteboard](/docs/api/rest/reference/Whiteboard/methods/#operation/DeleteAWhiteboardCollaborator) | `whiteboard:delete:collaborator:admin` |

### Document

| API Endpoint | Granular Scopes |
|--------------|-----------------|
| [Get a whiteboard](/docs/api/rest/reference/Whiteboard/methods/#operation/GetAWhiteboard) | `whiteboard:read:whiteboard:admin`, `whiteboard:read:whiteboard` |
| [Update whiteboard basic information](/docs/api/rest/reference/Whiteboard/methods/#operation/UpdateAWhiteboardMetadata) | `whiteboard:update:whiteboard:admin` |
| [Create a new whiteboard](/docs/api/rest/reference/Whiteboard/methods/#operation/newWhiteboardCreate) | `whiteboard:write:whiteboard` |
| [Delete a whiteboard](/docs/api/rest/reference/Whiteboard/methods/#operation/DeleteAWhiteboard) | `whiteboard:delete:whiteboard:admin`, `whiteboard:delete:whiteboard` |
| [List all whiteboards](/docs/api/rest/reference/Whiteboard/methods/#operation/ListWhiteboards) | `whiteboard:read:list_whiteboards:admin`, `whiteboard:read:list_whiteboards` |

### Export

| API Endpoint | Granular Scopes |
|--------------|-----------------|
| [Download whiteboard export](/docs/api/rest/reference/Whiteboard/methods/#operation/Downloadwhiteboardexport) | `whiteboard:read:export`, `whiteboard:read:export:admin` |
| [Get whiteboard export generation status](/docs/api/rest/reference/Whiteboard/methods/#operation/Getwhiteboardexportdatagenerationstatus) | `whiteboard:read:export`, `whiteboard:read:export:admin` |
| [Create whiteboard export](/docs/api/rest/reference/Whiteboard/methods/#operation/Createwhiteboardsexport) | `whiteboard:write:export`, `whiteboard:write:export:admin` |
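
An export flow that creates an export, checks its status, and downloads it spans two scopes: one `write` and one `read`. This sketch checks a token for both before starting, assuming the granted scopes arrive as a space-delimited string as in OAuth 2.0 (RFC 6749). `EXPORT_FLOW_SCOPES`, `missing_scopes`, and the sample string are hypothetical.

```python
# Hypothetical constant: user-level scopes from the Export rows.
EXPORT_FLOW_SCOPES = {
    "whiteboard:write:export",  # create the export
    "whiteboard:read:export",   # check status and download
}


def missing_scopes(scope_field, required):
    """Hypothetical helper: list required scopes absent from the token."""
    # Assumption: scope_field is space-delimited, as in RFC 6749.
    return sorted(required - set(scope_field.split()))


# Hypothetical granted-scope string that lacks the read scope.
gaps = missing_scopes(
    "whiteboard:write:export whiteboard:read:whiteboard", EXPORT_FLOW_SCOPES
)  # ["whiteboard:read:export"]
```

The Import table shows a similar split between `whiteboard:write:import` and `whiteboard:read:import`.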

### File

| API Endpoint | Granular Scopes |
|--------------|-----------------|
| [Download an imported whiteboard file](/docs/api/rest/reference/Whiteboard/methods/#operation/Downloadembeddedwhiteboardfile) | `whiteboard:read:file`, `whiteboard:read:file:admin` |
| [Upload a file for whiteboard import](/docs/api/rest/reference/Whiteboard/methods/#operation/Uploadfileforwhiteboardimport) | `whiteboard:write:file`, `whiteboard:write:file:admin` |

### Import

| API Endpoint | Granular Scopes |
|--------------|-----------------|
| [Get whiteboard import status](/docs/api/rest/reference/Whiteboard/methods/#operation/GetWhiteboardimportstatus) | `whiteboard:read:import:admin`, `whiteboard:read:import` |
| [Create a new whiteboard by import](/docs/api/rest/reference/Whiteboard/methods/#operation/CreateWhiteboardImport) | `whiteboard:write:import`, `whiteboard:write:import:admin` |

### Project

| API Endpoint | Granular Scopes |
|--------------|-----------------|
| [Share a project with new users](/docs/api/rest/reference/Whiteboard/methods/#operation/Shareaprojecttonewusers) | `whiteboard:write:project_collaborator`, `whiteboard:write:project_collaborator:admin` |
| [Move whiteboards to a project](/docs/api/rest/reference/Whiteboard/methods/#operation/Movewhiteboardstoproject) | `whiteboard:write:project_whiteboard`, `whiteboard:write:project_whiteboard:admin` |
| [Create a new project](/docs/api/rest/reference/Whiteboard/methods/#operation/Createproject) | `whiteboard:write:project`, `whiteboard:write:project:admin` |
| [Remove whiteboards from a project](/docs/api/rest/reference/Whiteboard/methods/#operation/Removewhiteboardsfromaproject) | `whiteboard:delete:project_whiteboard`, `whiteboard:delete:project_whiteboard:admin` |
| [Remove a collaborator from a project](/docs/api/rest/reference/Whiteboard/methods/#operation/Removethecollaboratorfromaproject) | `whiteboard:delete:project_collaborator:admin`, `whiteboard:delete:project_collaborator` |
| [Delete a project](/docs/api/rest/reference/Whiteboard/methods/#operation/Deleteproject) | `whiteboard:delete:project`, `whiteboard:delete:project:admin` |
| [Update project basic information](/docs/api/rest/reference/Whiteboard/methods/#operation/Updateproject) | `whiteboard:update:project:admin`, `whiteboard:update:project` |
| [List all projects](/docs/api/rest/reference/Whiteboard/methods/#operation/Listallprojects) | `whiteboard:read:list_projects:admin`, `whiteboard:read:list_projects` |
| [Get collaborators of a project](/docs/api/rest/reference/Whiteboard/methods/#operation/Getcollaboratorsofaproject) | `whiteboard:read:project_collaborator`, `whiteboard:read:project_collaborator:admin` |
| [Update project collaborators](/docs/api/rest/reference/Whiteboard/methods/#operation/Updateprojectcollaborators) | `whiteboard:update:project_collaborator`, `whiteboard:update:project_collaborator:admin` |
| [Get a project](/docs/api/rest/reference/Whiteboard/methods/#operation/Getaproject) | `whiteboard:read:project`, `whiteboard:read:project:admin` |

### Settings

| API Endpoint | Granular Scopes |
|--------------|-----------------|
| [Update whiteboard share setting](/docs/api/rest/reference/Whiteboard/methods/#operation/UpdateAWhiteboardShareSetting) | `whiteboard:update:share_setting:admin`, `whiteboard:update:share_setting` |

## Zoom Account


### Accounts

| API Endpoint | Granular Scopes |
|--------------|-----------------|
| [Upload virtual background files](/docs/api/rest/reference/account/methods/#operation/uploadVB) | `account:write:virtual_background_files:master`, `account:write:virtual_background_files:admin` |
| [Upload virtual background files](/docs/api/rest/reference/account/ma/#operation/uploadVB) | `account:write:virtual_background_files:master` |
| [Update an account's webinar registration settings](/docs/api/rest/reference/account/methods/#operation/accountSettingsRegistrationUpdate) | `account:update:registration_settings:master` |
| [Update an account's webinar registration settings](/docs/api/rest/reference/account/ma/#operation/accountSettingsRegistrationUpdate) | `account:update:registration_settings:master` |
| [Get sub account details](/docs/api/rest/reference/account/ma/#operation/GetSubAccountDetails) | `account:read:sub_account:master`, `account:read:sub_account:admin` |
| [Delete virtual background files](/docs/api/rest/reference/account/methods/#operation/delVB) | `account:delete:virtual_background_files:master`, `account:delete:virtual_background_files:admin` |
| [Delete virtual background files](/docs/api/rest/reference/account/ma/#operation/delVB) | `account:delete:virtual_background_files:master` |
| [List sub accounts](/docs/api/rest/reference/account/ma/#operation/accounts) | `account:read:list_sub_accounts:master` |
| [Get account settings](/docs/api/rest/reference/account/methods/#operation/accountSettings) | `account:read:settings:admin`, `account:read:settings:master` |
| [Get account settings](/docs/api/rest/reference/account/ma/#operation/accountSettings) | `account:read:settings:master` |
| [Update account settings](/docs/api/rest/reference/account/methods/#operation/accountSettingsUpdate) | `account:update:settings:admin`, `account:update:settings:master` |
| [Update account settings](/docs/api/rest/reference/account/ma/#operation/accountSettingsUpdate) | `account:update:settings:master` |
| [Get an account's webinar registration settings](/docs/api/rest/reference/account/methods/#operation/accountSettingsRegistration) | `account:read:registration_settings:master` |
| [Get an account's webinar registration settings](/docs/api/rest/reference/account/ma/#operation/accountSettingsRegistration) | `account:read:registration_settings:master` |
| [Create a sub account](/docs/api/rest/reference/account/ma/#operation/accountCreate) | `account:write:sub_account:master` |
| [Update the account owner](/docs/api/rest/reference/account/methods/#operation/UpdateTheAccountOwner) | `account:update:owner:master`, `account:update:owner:admin` |
| [Update the account owner](/docs/api/rest/reference/account/ma/#operation/UpdateTheAccountOwner) | `account:update:owner:master` |
| [Update options](/docs/api/rest/reference/account/ma/#operation/UpdateOptions) | `account:update:options:master` |
| [Get an account's managed domains](/docs/api/rest/reference/account/methods/#operation/accountManagedDomain) | `account:read:managed_domains:master` |
| [Get an account's managed domains](/docs/api/rest/reference/account/ma/#operation/accountManagedDomain) | `account:read:managed_domains:master` |
| [Get an account's trusted domains](/docs/api/rest/reference/account/methods/#operation/accountTrustedDomain) | `account:read:trusted_domains:master` |
| [Get an account's trusted domains](/docs/api/rest/reference/account/ma/#operation/accountTrustedDomain) | `account:read:trusted_domains:master` |
| [Disassociate a sub account](/docs/api/rest/reference/account/ma/#operation/DisassociateASubAccount) | `account:delete:sub_account:master` |
| [Update locked settings](/docs/api/rest/reference/account/methods/#operation/UpdateLockedSettings) | `account:update:lock_settings:master`, `account:update:lock_settings:admin` |
| [Update locked settings](/docs/api/rest/reference/account/ma/#operation/UpdateLockedSettings) | `account:update:lock_settings:master` |
| [Get locked settings](/docs/api/rest/reference/account/methods/#operation/getAccountLockSettings) | `account:read:lock_settings:master` |
| [Get locked settings](/docs/api/rest/reference/account/ma/#operation/getAccountLockSettings) | `account:read:lock_settings:master` |
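
Some `/methods/` rows in this table list only a `:master` scope, so the link path does not reveal whether an `:admin` variant exists. This sketch finds the operations with no `:admin` scope listed. `ACCOUNT_METHOD_SCOPES` and `master_only` are hypothetical names.

```python
# Hypothetical lookup table; values are copied from the /methods/ rows.
ACCOUNT_METHOD_SCOPES = {
    "accountSettings": ["account:read:settings:admin", "account:read:settings:master"],
    "accountManagedDomain": ["account:read:managed_domains:master"],
    "UpdateLockedSettings": [
        "account:update:lock_settings:master",
        "account:update:lock_settings:admin",
    ],
    "getAccountLockSettings": ["account:read:lock_settings:master"],
}


def master_only(table):
    """Hypothetical helper: operations whose listed scopes all end in ':master'."""
    return sorted(
        op for op, scopes in table.items()
        if all(scope.endswith(":master") for scope in scopes)
    )


master_only_ops = master_only(ACCOUNT_METHOD_SCOPES)
# ["accountManagedDomain", "getAccountLockSettings"]
```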

### Dashboards

| API Endpoint | Granular Scopes |
|--------------|-----------------|
| [Get top 25 issues of Zoom Rooms](/docs/api/rest/reference/account/methods/#operation/dashboardZoomRoomIssue) | `dashboard:read:issues_zoomroom:admin` |
| [Get top 25 issues of Zoom Rooms](/docs/api/rest/reference/account/ma/#operation/dashboardZoomRoomIssue) | `dashboard:read:issues_zoomroom:master` |
| [List client meeting satisfaction](/docs/api/rest/reference/account/methods/#operation/listMeetingSatisfaction) | `dashboard:read:meeting_survey:admin` |
| [List client meeting satisfaction](/docs/api/rest/reference/account/ma/#operation/listMeetingSatisfaction) | `dashboard:read:meeting_survey:master` |
| [Get webinar participant QoS](/docs/api/rest/reference/account/methods/#operation/dashboardWebinarParticipantQOS) | `dashboard:read:webinar_participant_qos:admin` |
| [Get webinar participant QoS](/docs/api/rest/reference/account/ma/#operation/dashboardWebinarParticipantQOS) | `dashboard:read:webinar_participant_qos:master` |
| [Get issues of Zoom Rooms](/docs/api/rest/reference/account/methods/#operation/dashboardIssueDetailZoomRoom) | `dashboard:read:issues_zoomroom:admin` |
| [Get issues of Zoom Rooms](/docs/api/rest/reference/account/ma/#operation/dashboardIssueDetailZoomRoom) | `dashboard:read:issues_zoomroom:master` |
| [Get Zoom meetings client feedback](/docs/api/rest/reference/account/methods/#operation/dashboardClientFeedbackDetail) | `dashboard:read:meeting_feedback:admin` |
| [Get Zoom meetings client feedback](/docs/api/rest/reference/account/ma/#operation/dashboardClientFeedbackDetail) | `dashboard:read:meeting_feedback:master` |
| [Get post-webinar feedback](/docs/api/rest/reference/account/methods/#operation/participantWebinarFeedback) | `dashboard:read:post_webinar_feedback:admin` |
| [Get post-webinar feedback](/docs/api/rest/reference/account/ma/#operation/participantWebinarFeedback) | `dashboard:read:post_webinar_feedback:master` |
| [Get post-meeting feedback](/docs/api/rest/reference/account/methods/#operation/participantFeedback) | `dashboard:read:post_meeting_feedback:admin` |
| [Get post-meeting feedback](/docs/api/rest/reference/account/ma/#operation/participantFeedback) | `dashboard:read:post_meeting_feedback:master` |
| [List meetings](/docs/api/rest/reference/account/methods/#operation/dashboardMeetings) | `dashboard:read:list_meetings:admin` |
| [List meetings](/docs/api/rest/reference/account/ma/#operation/dashboardMeetings) | `dashboard:read:list_meetings:master` |
| [Get Zoom Rooms details](/docs/api/rest/reference/account/methods/#operation/dashboardZoomRoom) | `dashboard:read:zoomroom:admin` |
| [Get Zoom Rooms details](/docs/api/rest/reference/account/ma/#operation/dashboardZoomRoom) | `dashboard:read:zoomroom:master` |
| [Get webinar participants](/docs/api/rest/reference/account/methods/#operation/dashboardWebinarParticipants) | `dashboard:read:list_webinar_participants:admin` |
| [Get webinar participants](/docs/api/rest/reference/account/ma/#operation/dashboardWebinarParticipants) | `dashboard:read:list_webinar_participants:master` |
| [Get top 25 Zoom Rooms with issues](/docs/api/rest/reference/account/methods/#operation/dashboardIssueZoomRoom) | `dashboard:read:list_zoomrooms:admin` |
| [Get top 25 Zoom Rooms with issues](/docs/api/rest/reference/account/ma/#operation/dashboardIssueZoomRoom) | `dashboard:read:list_zoomrooms:master` |
| [List Zoom Rooms](/docs/api/rest/reference/account/methods/#operation/dashboardZoomRooms) | `dashboard:read:list_zoomrooms:admin` |
| [List Zoom Rooms](/docs/api/rest/reference/account/ma/#operation/dashboardZoomRooms) | `dashboard:read:list_zoomrooms:master` |
| [Get webinar details](/docs/api/rest/reference/account/methods/#operation/dashboardWebinarDetail) | `dashboard:read:webinar:admin` |
| [Get webinar details](/docs/api/rest/reference/account/ma/#operation/dashboardWebinarDetail) | `dashboard:read:webinar:master` |
| [List webinars](/docs/api/rest/reference/account/methods/#operation/dashboardWebinars) | `dashboard:read:list_webinars:admin` |
| [List webinars](/docs/api/rest/reference/account/ma/#operation/dashboardWebinars) | `dashboard:read:list_webinars:master` |
| [List Zoom meetings client feedback](/docs/api/rest/reference/account/methods/#operation/dashboardClientFeedback) | `dashboard:read:list_meetings_feedback:admin` |
| [List Zoom meetings client feedback](/docs/api/rest/reference/account/ma/#operation/dashboardClientFeedback) | `dashboard:read:list_meetings_feedback:master` |
| [Get meeting quality scores](/docs/api/rest/reference/account/methods/#operation/dashboardQuality) | `dashboard:read:meeting_quality_score:admin` |
| [Get meeting quality scores](/docs/api/rest/reference/account/ma/#operation/dashboardQuality) | `dashboard:read:meeting_quality_score:master` |
| [List webinar participant QoS](/docs/api/rest/reference/account/methods/#operation/dashboardWebinarParticipantsQOS) | `dashboard:read:list_webinar_participants_qos:admin` |
| [List webinar participant QoS](/docs/api/rest/reference/account/ma/#operation/dashboardWebinarParticipantsQOS) | `dashboard:read:list_webinar_participants_qos:master` |
| [List meeting participant QoS](/docs/api/rest/reference/account/methods/#operation/dashboardMeetingParticipantsQOS) | `dashboard:read:list_meeting_participants_qos:admin` |
| [List meeting participant QoS](/docs/api/rest/reference/account/ma/#operation/dashboardMeetingParticipantsQOS) | `dashboard:read:list_meeting_participants_qos:master` |
| [Get CRC port usage](/docs/api/rest/reference/account/methods/#operation/dashboardCRC) | `dashboard:read:crc_port_usage:admin` |
| [Get CRC port usage](/docs/api/rest/reference/account/ma/#operation/dashboardCRC) | `dashboard:read:crc_port_usage:master` |
| [List the client versions](/docs/api/rest/reference/account/methods/#operation/getClientVersions) | `dashboard:read:client_versions:admin` |
| [List the client versions](/docs/api/rest/reference/account/ma/#operation/getClientVersions) | `dashboard:read:client_versions:master` |
| [Get webinar sharing/recording details](/docs/api/rest/reference/account/methods/#operation/dashboardWebinarParticipantShare) | `dashboard:read:webinar_sharing:admin` |
| [Get webinar sharing/recording details](/docs/api/rest/reference/account/ma/#operation/dashboardWebinarParticipantShare) | `dashboard:read:webinar_sharing:master` |
| [List meeting participants](/docs/api/rest/reference/account/methods/#operation/dashboardMeetingParticipants) | `dashboard:read:list_meeting_participants:admin` |
| [List meeting participants](/docs/api/rest/reference/account/ma/#operation/dashboardMeetingParticipants) | `dashboard:read:list_meeting_participants:master` |
| [Get chat metrics](/docs/api/rest/reference/account/methods/#operation/dashboardChat) | `dashboard:read:chat:admin` |
| [Get chat metrics](/docs/api/rest/reference/account/ma/#operation/dashboardChat) | `dashboard:read:chat:master` |
| [Get meeting sharing/recording details](/docs/api/rest/reference/account/methods/#operation/dashboardMeetingParticipantShare) | `dashboard:read:meeting_sharing:admin` |
| [Get meeting sharing/recording details](/docs/api/rest/reference/account/ma/#operation/dashboardMeetingParticipantShare) | `dashboard:read:meeting_sharing:master` |
| [Get meeting participant QoS](/docs/api/rest/reference/account/methods/#operation/dashboardMeetingParticipantQOS) | `dashboard:read:meeting_participant_qos:admin` |
| [Get meeting participant QoS](/docs/api/rest/reference/account/ma/#operation/dashboardMeetingParticipantQOS) | `dashboard:read:meeting_participant_qos:master` |
| [Get meeting details](/docs/api/rest/reference/account/methods/#operation/dashboardMeetingDetail) | `dashboard:read:meeting:admin` |
| [Get meeting details](/docs/api/rest/reference/account/ma/#operation/dashboardMeetingDetail) | `dashboard:read:meeting:master` |
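
The scope strings in this file follow the `<service>:<action>:<data_claim>:<access>` format, where `access` is empty (user), `admin`, or `master`. The sketch below splits a scope into those parts. `parse_scope` is a hypothetical name.

```python
from typing import NamedTuple, Optional


class Scope(NamedTuple):
    # Field names match the colon-separated parts of the granular scope format.
    service: str
    action: str
    data_claim: str
    access: Optional[str]  # "admin", "master", or None when there is no suffix


def parse_scope(scope: str) -> Scope:
    """Hypothetical helper: split a granular scope into its parts."""
    parts = scope.split(":")
    if len(parts) == 3:
        return Scope(*parts, None)
    # The access part is empty (user), "admin", or "master".
    if len(parts) == 4 and parts[3] in ("admin", "master"):
        return Scope(*parts)
    raise ValueError(f"unrecognized granular scope: {scope!r}")


print(parse_scope("dashboard:read:meeting:admin"))
# Scope(service='dashboard', action='read', data_claim='meeting', access='admin')
```

In the rows above, links under `/methods/` pair with the `:admin` scope and links under `/ma/` pair with the `:master` scope.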

### Data Requests

| API Endpoint | Granular Scopes |
|--------------|-----------------|
| [Get download link for data access request file](/docs/api/rest/reference/account/methods/#operation/DownloadfilesfromDataRequest) | `data_request:read:download:admin` |
| [Cancel data deletion request](/docs/api/rest/reference/account/methods/#operation/CancelDataRequest) | `data_request:delete:request:admin` |
| [List downloadable files for export data request](/docs/api/rest/reference/account/methods/#operation/GetDownloadableFilesforDataRequest) | `data_request:read:download:admin` |
| [List data request history](/docs/api/rest/reference/account/methods/#operation/GetDataRequestsHistory) | `data_request:read:history:admin` |
| [Create data (export/deletion) request](/docs/api/rest/reference/account/methods/#operation/CreateDataAccessRequest) | `data_request:write:request:admin` |
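
Two of these operations share `data_request:read:download:admin`, so a workflow can need fewer scopes than it has calls. A minimal sketch of collecting the distinct scopes for a set of operations follows. The mapping is copied from the table; `scopes_for` and the three-step export flow are hypothetical.

```python
# Operation IDs and scopes copied from the Data Requests table.
REQUIRED_SCOPE = {
    "DownloadfilesfromDataRequest": "data_request:read:download:admin",
    "CancelDataRequest": "data_request:delete:request:admin",
    "GetDownloadableFilesforDataRequest": "data_request:read:download:admin",
    "GetDataRequestsHistory": "data_request:read:history:admin",
    "CreateDataAccessRequest": "data_request:write:request:admin",
}


def scopes_for(operations):
    """Hypothetical helper: return the distinct scopes the operations need."""
    return sorted({REQUIRED_SCOPE[op] for op in operations})


# Assumed example flow: create an export, list its files, get a download link.
export_flow = [
    "CreateDataAccessRequest",
    "GetDownloadableFilesforDataRequest",
    "DownloadfilesfromDataRequest",
]
print(scopes_for(export_flow))
# ['data_request:read:download:admin', 'data_request:write:request:admin']
```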

### Information Barriers

| API Endpoint | Granular Scopes |
|--------------|-----------------|
| [Remove an Information Barrier policy](/docs/api/rest/reference/account/methods/#operation/InformationBarriersDelete) | `information_barrier:delete:policy:admin` |
| [Remove an Information Barrier policy](/docs/api/rest/reference/account/ma/#operation/InformationBarriersDelete) | `information_barrier:delete:policy:master` |
| [Update an Information Barrier policy](/docs/api/rest/reference/account/methods/#operation/InformationBarriersUpdate) | `information_barrier:update:policy:admin` |
| [Update an Information Barrier policy](/docs/api/rest/reference/account/ma/#operation/InformationBarriersUpdate) | `information_barrier:update:policy:master` |
| [Get an Information Barrier policy by ID](/docs/api/rest/reference/account/methods/#operation/InformationBarriersGet) | `information_barrier:read:policy:admin` |
| [Get an Information Barrier policy by ID](/docs/api/rest/reference/account/ma/#operation/InformationBarriersGet) | `information_barrier:read:policy:master` |
| [List Information Barrier policies](/docs/api/rest/reference/account/methods/#operation/InformationBarriersList) | `information_barrier:read:list_policies:admin` |
| [List Information Barrier policies](/docs/api/rest/reference/account/ma/#operation/InformationBarriersList) | `information_barrier:read:list_policies:master` |
| [Create an Information Barrier policy](/docs/api/rest/reference/account/methods/#operation/InformationBarriersCreate) | `information_barrier:write:policy:admin` |
| [Create an Information Barrier policy](/docs/api/rest/reference/account/ma/#operation/InformationBarriersCreate) | `information_barrier:write:policy:master` |

### Roles

| API Endpoint | Granular Scopes |
|--------------|-----------------|
| [Unassign a role](/docs/api/rest/reference/account/methods/#operation/roleMemberDelete) | `role:delete:member`, `role:delete:member:admin` |
| [Unassign a role](/docs/api/rest/reference/account/ma/#operation/roleMemberDelete) | `role:delete:member:master` |
| [List roles](/docs/api/rest/reference/account/methods/#operation/roles) | `role:read:list_roles`, `role:read:list_roles:admin` |
| [List roles](/docs/api/rest/reference/account/ma/#operation/roles) | `role:read:list_roles:master` |
| [Update role information](/docs/api/rest/reference/account/methods/#operation/updateRole) | `role:update:role`, `role:update:role:admin` |
| [Update role information](/docs/api/rest/reference/account/ma/#operation/updateRole) | `role:update:role:master` |
| [Delete a role](/docs/api/rest/reference/account/methods/#operation/deleteRole) | `role:delete:role`, `role:delete:role:admin` |
| [Delete a role](/docs/api/rest/reference/account/ma/#operation/deleteRole) | `role:delete:role:master` |
| [Get role information](/docs/api/rest/reference/account/methods/#operation/getRoleInformation) | `role:read:role`, `role:read:role:admin` |
| [Get role information](/docs/api/rest/reference/account/ma/#operation/getRoleInformation) | `role:read:role:master` |
| [List members in a role](/docs/api/rest/reference/account/methods/#operation/roleMembers) | `role:read:list_members`, `role:read:list_members:admin` |
| [List members in a role](/docs/api/rest/reference/account/ma/#operation/roleMembers) | `role:read:list_members:master` |
| [Create a role](/docs/api/rest/reference/account/methods/#operation/createRole) | `role:write:role`, `role:write:role:admin` |
| [Create a role](/docs/api/rest/reference/account/ma/#operation/createRole) | `role:write:role:master` |
| [Assign a role](/docs/api/rest/reference/account/methods/#operation/AddRoleMembers) | `role:write:member`, `role:write:member:admin` |
| [Assign a role](/docs/api/rest/reference/account/ma/#operation/AddRoleMembers) | `role:write:member:master` |
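
Rows such as List roles name two scopes for one endpoint. The sketch below checks a token's grants before making a call, under two assumptions: either listed scope is sufficient, and the granted scopes arrive as one space-delimited string (the OAuth 2.0 convention). `can_call` is a hypothetical helper.

```python
# Scopes copied from the /methods/ rows of the Roles table.
ACCEPTED_SCOPES = {
    "roles": {"role:read:list_roles", "role:read:list_roles:admin"},
    "createRole": {"role:write:role", "role:write:role:admin"},
    "deleteRole": {"role:delete:role", "role:delete:role:admin"},
}


def can_call(operation: str, granted: str) -> bool:
    """Hypothetical check: True if any accepted scope was granted."""
    # Assumption: `granted` is space-delimited and one matching scope suffices.
    return not ACCEPTED_SCOPES[operation].isdisjoint(granted.split())


granted = "role:read:list_roles:admin role:write:role:admin"
print(can_call("roles", granted))       # True
print(can_call("deleteRole", granted))  # False
```

The comparison is on whole strings, so `role:read:list_roles:master` does not match the `/methods/` row by prefix.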

### Survey Management

| API Endpoint | Granular Scopes |
|--------------|-----------------|
| [Get survey info](/docs/api/rest/reference/account/methods/#operation/getSurveyInfo) | `survey_management:read:survey:admin` |
| [Get survey info](/docs/api/rest/reference/account/ma/#operation/getSurveyInfo) | `survey_management:read:survey:master` |
| [Get survey instances](/docs/api/rest/reference/account/methods/#operation/getSurveyInstancesInfo) | `survey_management:read:list_survey_instances:admin` |
| [Get survey instances](/docs/api/rest/reference/account/ma/#operation/getSurveyInstancesInfo) | `survey_management:read:list_survey_instances:master` |
| [Get survey answers](/docs/api/rest/reference/account/methods/#operation/getSurveyAnswers) | `survey_management:read:list_survey_answers:admin` |
| [Get survey answers](/docs/api/rest/reference/account/ma/#operation/getSurveyAnswers) | `survey_management:read:list_survey_answers:master` |
| [Get surveys](/docs/api/rest/reference/account/methods/#operation/getAccountSurveys) | `survey_management:read:list_surveys:admin` |
| [Get surveys](/docs/api/rest/reference/account/ma/#operation/getAccountSurveys) | `survey_management:read:list_surveys:master` |

## Zoom Auto Dialer


### Prospect Management

| API Endpoint | Granular Scopes |
|--------------|-----------------|
| [Next OAuth error messages](/docs/integrations/oauth-error-messages/) | `zoom_auto_dialer:update:prospects:admin` |

## Zoom Billing


### Billing

| API Endpoint | Granular Scopes |
|--------------|-----------------|
| [Cancel a base plan](/docs/api/rest/reference/billing/ma/#operation/CancelABasePlan) | `billing:update:cancel_plan:master` |
| [Download subaccounts' billing invoice reports](/docs/api/rest/reference/billing/ma/#operation/downloadBillingInvoiceReport) | `billing:read:download_invoice_reports:master` |
| [Download an invoice file](/docs/api/rest/reference/billing/ma/#operation/downloadInvoicePDF) | `billing:read:download_invoice_file:master` |
| [Get account plan information](/docs/api/rest/reference/billing/ma/#operation/GetAccountPlanInformation) | `billing:read:plan_information:master`, `billing:read:plan_information:admin` |
| [Update billing information](/docs/api/rest/reference/billing/ma/#operation/UpdateBillingInformation) | `billing:update:billing_information:master` |
| [List upcoming renewal accounts](/docs/api/rest/reference/billing/ma/#operation/Getupcomingrenewalaccounts) | `billing:read:list_upcoming_renewal_accounts:master` |
| [Update a base plan](/docs/api/rest/reference/billing/ma/#operation/UpdateABasePlan) | `billing:update:plan:master` |
| [Get invoice details](/docs/api/rest/reference/billing/ma/#operation/GetInvoiceDetails) | `billing:read:invoice_details:master`, `billing:read:invoice_details:admin` |
| [Update an account's additional plan](/docs/api/rest/reference/billing/ma/#operation/UpdateAnAccount'sAdditionalPlan) | `billing:update:additional_plans:master` |
| [Get billing information](/docs/api/rest/reference/billing/ma/#operation/GetBillingInformation) | `billing:read:billing_information:master`, `billing:read:billing_information:admin` |
| [List billing invoices](/docs/api/rest/reference/billing/ma/#operation/ListBillingInvoices) | `billing:read:list_invoices:master`, `billing:read:list_invoices:admin` |
| [Get plan usage](/docs/api/rest/reference/billing/ma/#operation/GetPlanUsage) | `billing:read:plan_usage:master`, `billing:read:plan_usage:admin` |
| [Subscribe subaccount to an additional plan](/docs/api/rest/reference/billing/ma/#operation/SubscribeAccountToAnAdditionalPlan) | `billing:write:subscribe_additional_plans:master` |
| [Cancel additional plans](/docs/api/rest/reference/billing/ma/#operation/CancelAdditionalPlans) | `billing:update:cancel_additional_plans:master` |
| [Download an invoice file (v2)](/docs/api/rest/reference/billing/ma/#operation/downloadInvoicePDFFile) | `billing:read:download_invoice_file:master` |
| [Delete subaccounts' billing invoice report](/docs/api/rest/reference/billing/ma/#operation/deleteBillingInvoiceReport) | `billing:delete:invoice_report:master` |
| [Subscribe an account to a plan](/docs/api/rest/reference/billing/ma/#operation/SubscribeAccountToAPlan) | `billing:write:subscribe_plan:master` |
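
Every Billing row lists a `:master` scope, but only five read operations also list an `:admin` scope. A short sketch of filtering operations by that suffix, using a four-row subset of the table; `operations_at_level` is hypothetical and assumes the suffix alone marks the level.

```python
# A subset of the Billing table: operation ID -> listed scopes.
BILLING_SCOPES = {
    "CancelABasePlan": ["billing:update:cancel_plan:master"],
    "UpdateBillingInformation": ["billing:update:billing_information:master"],
    "ListBillingInvoices": [
        "billing:read:list_invoices:master",
        "billing:read:list_invoices:admin",
    ],
    "GetPlanUsage": [
        "billing:read:plan_usage:master",
        "billing:read:plan_usage:admin",
    ],
}


def operations_at_level(level: str) -> list:
    """Hypothetical helper: operations that list a scope ending in `level`."""
    suffix = f":{level}"  # Assumption: the last segment marks the level.
    return sorted(
        op for op, scopes in BILLING_SCOPES.items()
        if any(scope.endswith(suffix) for scope in scopes)
    )


print(operations_at_level("admin"))
# ['GetPlanUsage', 'ListBillingInvoices']
```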

## Zoom Calendar


### ACL

| API Endpoint | Granular Scopes |
|--------------|-----------------|
| [Create a new ACL rule](/docs/api/rest/reference/zoom-calendar/methods/#operation/Insertacl) | `calendar:write:acl`, `calendar:write:acl:admin` |
| [Delete an existing ACL rule](/docs/api/rest/reference/zoom-calendar/methods/#operation/Deleteacl) | `calendar:delete:acl`, `calendar:delete:acl:admin` |
| [Update the specified ACL rule](/docs/api/rest/reference/zoom-calendar/methods/#operation/Patchacl) | `calendar:update:acl`, `calendar:update:acl:admin` |
| [List ACL rules of the specified calendar](/docs/api/rest/reference/zoom-calendar/methods/#operation/Listacl) | `calendar:read:list_acl`, `calendar:read:list_acl:admin` |
| [Get the specified ACL rule](/docs/api/rest/reference/zoom-calendar/methods/#operation/Getacl) | `calendar:read:acl`, `calendar:read:acl:admin` |

### Calendar List

| API Endpoint | Granular Scopes |
|--------------|-----------------|
| [Insert an existing calendar into the user's own calendarList](/docs/api/rest/reference/zoom-calendar/methods/#operation/InsertcalendarList) | `calendar:write:calendar_list` |
| [Delete an existing calendar from the user's own calendarList](/docs/api/rest/reference/zoom-calendar/methods/#operation/DeletecalendarList) | `calendar:delete:calendar_list` |
| [List the calendars in the user's own calendarList](/docs/api/rest/reference/zoom-calendar/methods/#operation/ListcalendarList) | `calendar:read:list_calendar_lists` |
| [Update an existing calendar in the user's own calendarList](/docs/api/rest/reference/zoom-calendar/methods/#operation/PatchcalendarList) | `calendar:update:calendar_list` |
| [Get a specified calendar from the user's own calendarList](/docs/api/rest/reference/zoom-calendar/methods/#operation/GetcalendarList) | `calendar:read:calendar_list` |

### Calendars

| API Endpoint | Granular Scopes |
|--------------|-----------------|
| [Get the specified calendar](/docs/api/rest/reference/zoom-calendar/methods/#operation/Getcalendar) | `calendar:read:calendar`, `calendar:read:calendar:admin` |
| [Delete a calendar owned by a user](/docs/api/rest/reference/zoom-calendar/methods/#operation/Deletecalendar) | `calendar:delete:calendar`, `calendar:delete:calendar:admin` |
| [Create a new secondary calendar](/docs/api/rest/reference/zoom-calendar/methods/#operation/Insertcalendar) | `calendar:write:calendar`, `calendar:write:calendar:admin` |
| [Update the specified calendar](/docs/api/rest/reference/zoom-calendar/methods/#operation/Patchcalendar) | `calendar:update:calendar`, `calendar:update:calendar:admin` |

### Colors

| API Endpoint | Granular Scopes |
|--------------|-----------------|
| [Get the color definitions for calendars and events](/docs/api/rest/reference/zoom-calendar/methods/#operation/Getcolor) | `calendar:read:color`, `calendar:read:color:admin` |

### Events

| API Endpoint | Granular Scopes |
|--------------|-----------------|
| [Quick add an event to the specified calendar](/docs/api/rest/reference/zoom-calendar/methods/#operation/Quickaddevent) | `calendar:write:quick_add_event`, `calendar:write:quick_add_event:admin` |
| [Move the specified event from one calendar to another](/docs/api/rest/reference/zoom-calendar/methods/#operation/Moveevent) | `calendar:write:move_event`, `calendar:write:move_event:admin` |
| [Get the specified event on the specified calendar](/docs/api/rest/reference/zoom-calendar/methods/#operation/Getevent) | `calendar:read:event`, `calendar:read:event:admin` |
| [Update the specified event on the specified calendar](/docs/api/rest/reference/zoom-calendar/methods/#operation/Patchevent) | `calendar:update:event`, `calendar:update:event:admin` |
| [Import an event into the specified calendar](/docs/api/rest/reference/zoom-calendar/methods/#operation/Importevent) | `calendar:write:import_event`, `calendar:write:import_event:admin` |
| [List events on the specified calendar](/docs/api/rest/reference/zoom-calendar/methods/#operation/Listevent) | `calendar:read:list_events`, `calendar:read:list_events:admin` |
| [Insert a new event into the specified calendar](/docs/api/rest/reference/zoom-calendar/methods/#operation/Insertevent) | `calendar:write:event`, `calendar:write:event:admin` |
| [List all instances of the specified recurring event](/docs/api/rest/reference/zoom-calendar/methods/#operation/Instanceevent) | `calendar:read:instance_event`, `calendar:read:instance_event:admin` |
| [Delete an existing event from the specified calendar](/docs/api/rest/reference/zoom-calendar/methods/#operation/Deleteevent) | `calendar:delete:event`, `calendar:delete:event:admin` |

### Freebusy

| API Endpoint | Granular Scopes |
|--------------|-----------------|
| [Query free/busy information for a set of calendars](/docs/api/rest/reference/zoom-calendar/methods/#operation/Queryfreebusy) | `calendar:read:list_events`, `calendar:read:list_events:admin` |

### Settings

| API Endpoint | Granular Scopes |
|--------------|-----------------|
| [Get the specified user calendar settings of the authenticated user](/docs/api/rest/reference/zoom-calendar/methods/#operation/Getsetting) | `calendar:read:setting` |
| [List all user calendar settings of the authenticated user](/docs/api/rest/reference/zoom-calendar/methods/#operation/Listsettings) | `calendar:read:list_settings` |
| [Patch the specified user calendar settings of the authenticated user](/docs/api/rest/reference/zoom-calendar/methods/#operation/Patchsetting) | `calendar:update:setting`, `calendar:update:setting:admin` |
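
Not every Calendar operation has an `:admin` variant: the calendarList operations and the two settings reads list only an unsuffixed scope. The sketch below picks the scope matching a desired level and fails loudly when the table has none. `pick_scope` is hypothetical, and calling an unsuffixed scope "user" level is an assumption.

```python
# Scopes copied from the Zoom Calendar tables.
CALENDAR_SCOPES = {
    "Getsetting": ["calendar:read:setting"],
    "Patchsetting": ["calendar:update:setting", "calendar:update:setting:admin"],
    "ListcalendarList": ["calendar:read:list_calendar_lists"],
}


def pick_scope(operation: str, level: str) -> str:
    """Hypothetical helper: return the listed scope for the given level."""
    for scope in CALENDAR_SCOPES[operation]:
        parts = scope.split(":")
        # Assumption: a scope with no fourth segment is "user" level.
        scope_level = parts[3] if len(parts) == 4 else "user"
        if scope_level == level:
            return scope
    raise LookupError(f"{operation} lists no {level}-level scope")


print(pick_scope("Patchsetting", "admin"))  # calendar:update:setting:admin
print(pick_scope("Getsetting", "user"))     # calendar:read:setting
```

Raising instead of appending `:admin` avoids requesting a scope name that the tables do not list.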

## Zoom Clips


### Clips

| API Endpoint | Granular Scopes |
|--------------|-----------------|
| [List all clips](/docs/api/rest/reference/clips/methods/#operation/GetUserClips) | `clips:read:list_user_clips`, `clips:read:list_user_clips:admin` |
| [List all clips](/docs/api/rest/reference/clips/ma/#operation/GetUserClips) | `clips:read:list_user_clips:master` |

### Collaborator

| API Endpoint | Granular Scopes |
|--------------|-----------------|
| [Remove a collaborator from a clip](/docs/api/rest/reference/clips/methods/#operation/DeleteCollaborator) | `clips:delete:collaborators`, `clips:delete:collaborators:admin` |
| [Get collaborators of a clip](/docs/api/rest/reference/clips/methods/#operation/GetClipCollaborators) | `clips:read:list_collaborator`, `clips:read:list_collaborator:admin` |

### Comment

| API Endpoint | Granular Scopes |
|--------------|-----------------|
| [List clip comments](/docs/api/rest/reference/clips/methods/#operation/Listclipcomments) | `clips:read:list_comments`, `clips:read:list_comments:admin` |
| [Delete a comment](/docs/api/rest/reference/clips/methods/#operation/Deleteacomment) | `clips:delete:comment`, `clips:delete:comment:admin` |

### Download

| API Endpoint | Granular Scopes |
|--------------|-----------------|
| [Download a clip](/docs/api/rest/reference/clips/methods/#operation/downloadClip) | `clips:read:download_clip`, `clips:read:download_clip:admin` |

### Single

| API Endpoint | Granular Scopes |
|--------------|-----------------|
| [Delete a clip (soft delete)](/docs/api/rest/reference/clips/methods/#operation/DeleteClip) | `clips:delete:clip`, `clips:delete:clip:admin` |
| [Get a clip](/docs/api/rest/reference/clips/methods/#operation/GetClipById) | `clips:read:clip`, `clips:read:clip:admin` |

### Transfer

| API Endpoint | Granular Scopes |
|--------------|-----------------|
| [Transfer task status check](/docs/api/rest/reference/clips/methods/#operation/Transfertaskstatuscheck) | `clips:read:transfer_task_status:admin` |
| [Transfer clips owner](/docs/api/rest/reference/clips/methods/#operation/Transferclipsowner) | `clips:write:transfer_owner:admin` |

## Zoom Commerce


### Account Management

| API Endpoint | Granular Scopes |
|--------------|-----------------|
| [Get the list of all accounts associated with a Zoom Partner/Sub-Reseller, by the account type](/docs/api/rest/reference/commerce/methods/#operation/getAllAccounts) | `zoom_commerce:read:account:admin` |
| [Get the account details for a Zoom Partner/Subreseller/End Customer](/docs/api/rest/reference/commerce/methods/#operation/getAccountDetails) | `zoom_commerce:read:account:admin` |
| [Create an end customer account](/docs/api/rest/reference/commerce/methods/#operation/createAccount) | `zoom_commerce:write:sub_account:admin` |
| [Add contacts to an existing end customer or your own account](/docs/api/rest/reference/commerce/methods/#operation/addAccountContact) | `zoom_commerce:update:account:admin` |

### Billing

| API Endpoint | Granular Scopes |
|--------------|-----------------|
| [Get the PDF document for a billing document ID](/docs/api/rest/reference/commerce/methods/#operation/downloadBillingDoc) | `zoom_commerce:read:billing_documents:admin` |
| [Get all billing documents for a distributor or a reseller](/docs/api/rest/reference/commerce/methods/#operation/getAllBillingDocs) | `zoom_commerce:read:billing_documents:admin` |
| [Get detailed information about a specific invoice for a distributor or a reseller](/docs/api/rest/reference/commerce/methods/#operation/getInvoiceDetail) | `zoom_commerce:read:billing_documents:admin` |

### Deal Registration

| API Endpoint | Granular Scopes |
|--------------|-----------------|
| [Gets details of a deal registration by the deal registration](/docs/api/rest/reference/commerce/methods/#operation/getDealRegDetails) | `zoom_commerce:read:deal_registration:admin` |
| [Retrieves all valid Zoom Campaigns which a deal registration can be associated with.](/docs/api/rest/reference/commerce/methods/#operation/getCampaigns) | `zoom_commerce:read:deal_registration:admin` |
| [Creates a new deal registration for a partner](/docs/api/rest/reference/commerce/methods/#operation/createDealReg) | `zoom_commerce:write:deal_registration:admin` |
| [Updates an existing deal registration](/docs/api/rest/reference/commerce/methods/#operation/Updatesanexistingdealregistration) | `zoom_commerce:write:deal_registration:admin` |
| [Gets all valid Deal Registrations for a partner](/docs/api/rest/reference/commerce/methods/#operation/getAllDealRegs) | `zoom_commerce:read:deal_registration:admin` |

### Order

| API Endpoint | Granular Scopes |
|--------------|-----------------|
| [Preview delta order metrics and subscriptions in an order](/docs/api/rest/reference/commerce/methods/#operation/createOrderPreview) | `zoom_commerce:write:order:admin` |
| [Get order details by order reference ID](/docs/api/rest/reference/commerce/methods/#operation/getOrderDetails) | `zoom_commerce:read:order:admin` |
| [Create a subscription order for a Zoom partner](/docs/api/rest/reference/commerce/methods/#operation/createOrder) | `zoom_commerce:write:order:admin` |
| [Get all orders for a Zoom partner](/docs/api/rest/reference/commerce/methods/#operation/getAllOrders) | `zoom_commerce:read:order:admin` |

### Platform

| API Endpoint | Granular Scopes |
|--------------|-----------------|
| [Gets details of all files associated with a quote or deal registration](/docs/api/rest/reference/commerce/methods/#operation/allFileDetails) | `zoom_commerce:read:file:admin` |
| [Download a file associated with a quote or deal registration.](/docs/api/rest/reference/commerce/methods/#operation/downloadFile.) | `zoom_commerce:read:file:admin` |
| [Upload an attachment pdf file in context of a deal registration or quote](/docs/api/rest/reference/commerce/methods/#operation/uploadFile) | `zoom_commerce:write:file:admin` |

### Product Catalog

| API Endpoint | Granular Scopes |
|--------------|-----------------|
| [Get the details for a Zoom product or offer](/docs/api/rest/reference/commerce/methods/#operation/getOfferDetail) | `zoom_commerce:read:product_catalog:admin` |
| [Get the pricebook as a downloadable file](/docs/api/rest/reference/commerce/methods/#operation/downloadPricebook) | `zoom_commerce:read:product_catalog:admin` |
| [Get the Zoom product catalog for a Zoom partner](/docs/api/rest/reference/commerce/methods/#operation/getOffers) | `zoom_commerce:read:product_catalog:admin` |

### Quote

| API Endpoint | Granular Scopes |
|--------------|-----------------|
| [Get all quotes for a Zoom partner](/docs/api/rest/reference/commerce/methods/#operation/getAllQuotes) | `zoom_commerce:read:quote:admin` |
| [Preview delta quote metrics and subscriptions in a quote](/docs/api/rest/reference/commerce/methods/#operation/createQuotePreview) | `zoom_commerce:write:quote:admin` |
| [Submit a subscription quote for provisioning](/docs/api/rest/reference/commerce/methods/#operation/provisionQuote) | `zoom_commerce:write:quote:admin` |
| [Update a subscription quote for a Zoom partner](/docs/api/rest/reference/commerce/methods/#operation/updateQuote) | `zoom_commerce:write:quote:admin` |
| [Create a subscription quote for a Zoom partner](/docs/api/rest/reference/commerce/methods/#operation/createQuote) | `zoom_commerce:write:quote:admin` |
| [Get quote details by quote reference ID](/docs/api/rest/reference/commerce/methods/#operation/getQuoteDetails) | `zoom_commerce:read:quote:admin` |
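
A single scope can unlock several operations: `zoom_commerce:write:quote:admin` covers preview, provisioning, update, and create. One way to review what a grant exposes is to invert the table, as in this sketch. The mapping is copied from the rows above; `operations_by_scope` is a hypothetical helper.

```python
from collections import defaultdict

# Operation IDs and scopes copied from the Quote table.
QUOTE_SCOPES = {
    "getAllQuotes": "zoom_commerce:read:quote:admin",
    "createQuotePreview": "zoom_commerce:write:quote:admin",
    "provisionQuote": "zoom_commerce:write:quote:admin",
    "updateQuote": "zoom_commerce:write:quote:admin",
    "createQuote": "zoom_commerce:write:quote:admin",
    "getQuoteDetails": "zoom_commerce:read:quote:admin",
}


def operations_by_scope(table: dict) -> dict:
    """Hypothetical helper: map each scope to the operations it covers."""
    index = defaultdict(list)
    for operation, scope in table.items():
        index[scope].append(operation)
    return dict(index)


index = operations_by_scope(QUOTE_SCOPES)
print(index["zoom_commerce:write:quote:admin"])
# ['createQuotePreview', 'provisionQuote', 'updateQuote', 'createQuote']
```

`updateQuote` needs a `write` scope rather than an `update` one, so look scopes up in the table instead of deriving them from the operation's verb.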

### Subscription

| API Endpoint | Granular Scopes |
|--------------|-----------------|
| [Get subscription details for a given subscription number](/docs/api/rest/reference/commerce/methods/#operation/getSubscriptionDetails) | `zoom_commerce:read:subscription:admin` |
| [Get trial details for an end customer by their Zoom account number or the trial ID](/docs/api/rest/reference/commerce/methods/#operation/getTrialDetails) | `zoom_commerce:read:subscription:admin` |
| [Get paid subscriptions for a Zoom partner](/docs/api/rest/reference/commerce/methods/#operation/getAllSubscriptions) | `zoom_commerce:read:subscription:admin` |
| [Get trial subscriptions for a Zoom partner](/docs/api/rest/reference/commerce/methods/#operation/getAllTrialSubscriptions) | `zoom_commerce:read:subscription:admin` |
| [Get subscription changes/versions for a given subscription number](/docs/api/rest/reference/commerce/methods/#operation/getSubscriptionVersions) | `zoom_commerce:read:subscription:admin` |

## Zoom Events


### Attendee Actions

| API Endpoint | Granular Scopes |
|--------------|-----------------|
| [Update event attendee actions](/docs/api/rest/reference/event/methods/#operation/UpdateEventAttendeeActions) | `zoom_events:update:batch_attendee_actions`, `zoom_events:update:batch_attendee_actions:admin` |
| [List event attendee actions](/docs/api/rest/reference/event/methods/#operation/ListEventAttendeeActions) | `zoom_events:read:list_attendee_actions`, `zoom_events:read:list_attendee_actions:admin` |
| [List session attendee actions](/docs/api/rest/reference/event/methods/#operation/ListSessionAttendeeActions) | `zoom_events:read:list_session_attendee_actions`, `zoom_events:read:list_session_attendee_actions:admin` |
| [Update session attendee actions](/docs/api/rest/reference/event/methods/#operation/UpdateSessionAttendeeActions) | `zoom_events:update:batch_session_attendee_actions`, `zoom_events:update:batch_session_attendee_actions:admin` |

### Co-Editors

| API Endpoint | Granular Scopes |
|--------------|-----------------|
| [Add or remove event co-editors](/docs/api/rest/reference/event/methods/#operation/coeditoractions) | `zoom_events:write:coeditor`, `zoom_events:write:coeditor:admin` |
| [List co-editors](/docs/api/rest/reference/event/methods/#operation/getCoEditors) | `zoom_events:read:list_coeditors`, `zoom_events:read:list_coeditors:admin` |

### Emails

| API Endpoint | Granular Scopes |
|--------------|-----------------|
| [List event emails sent status](/docs/api/rest/reference/event/methods/#operation/listEmailSentStatuses) | `zoom_events:read:list_emails_status`, `zoom_events:read:list_emails_status:admin` |
| [List event email types](/docs/api/rest/reference/event/methods/#operation/listEmailTypes) | `zoom_events:read:list_email_types`, `zoom_events:read:list_email_types:admin` |

### Event Access

| API Endpoint | Granular Scopes |
|--------------|-----------------|
| [List event access links](/docs/api/rest/reference/event/methods/#operation/getEventAccessLinks) | `zoom_events:read:list_access_links`, `zoom_events:read:list_access_links:admin` |
| [Get event access link](/docs/api/rest/reference/event/methods/#operation/GetEventAccessLink) | `zoom_events:read:access_links`, `zoom_events:read:access_links:admin` |
| [Update event access](/docs/api/rest/reference/event/methods/#operation/updateEventAccess) | `zoom_events:update:access_links`, `zoom_events:update:access_links:admin` |
| [Delete event access link](/docs/api/rest/reference/event/methods/#operation/deleteEventAccessLink) | `zoom_events:delete:access_links`, `zoom_events:delete:access_links:admin` |
| [Create event access link](/docs/api/rest/reference/event/methods/#operation/createEventAccessLink) | `zoom_events:write:access_links`, `zoom_events:write:access_links:admin` |

### Events

| API Endpoint | Granular Scopes |
|--------------|-----------------|
| [List events](/docs/api/rest/reference/event/methods/#operation/getEvents) | `zoom_events:read:list_events`, `zoom_events:read:list_events:admin` |
| [Get an event](/docs/api/rest/reference/event/methods/#operation/getEventInfo) | `zoom_events:read:event`, `zoom_events:read:event:admin` |
| [Delete an event](/docs/api/rest/reference/event/methods/#operation/deleteEvent) | `zoom_events:delete:event`, `zoom_events:delete:event:admin` |
| [Event actions](/docs/api/rest/reference/event/methods/#operation/EventActions) | `zoom_events:write:event`, `zoom_events:write:event:admin` |
| [Update an event](/docs/api/rest/reference/event/methods/#operation/updateEvent) | `zoom_events:update:event`, `zoom_events:update:event:admin` |
| [Create an event](/docs/api/rest/reference/event/methods/#operation/createEvent) | `zoom_events:write:event`, `zoom_events:write:event:admin` |

### Exhibitors

| API Endpoint | Granular Scopes |
|--------------|-----------------|
| [Create an exhibitor](/docs/api/rest/reference/event/methods/#operation/createExhibitor) | `zoom_events:write:exhibitor`, `zoom_events:write:exhibitor:admin` |
| [List exhibitors](/docs/api/rest/reference/event/methods/#operation/getExhibitors) | `zoom_events:read:list_exhibitors`, `zoom_events:read:list_exhibitors:admin` |
| [Update an exhibitor for an event](/docs/api/rest/reference/event/methods/#operation/updateExhibitor) | `zoom_events:update:exhibitor`, `zoom_events:update:exhibitor:admin` |
| [Delete an exhibitor](/docs/api/rest/reference/event/methods/#operation/deleteExhibitor) | `zoom_events:delete:exhibitor`, `zoom_events:delete:exhibitor:admin` |
| [List sponsor tiers](/docs/api/rest/reference/event/methods/#operation/ListSponsorTiers) | `zoom_events:read:list_sponsor_tiers`, `zoom_events:read:list_sponsor_tiers:admin` |
| [Get an exhibitor](/docs/api/rest/reference/event/methods/#operation/getExhibitorInfo) | `zoom_events:read:exhibitor`, `zoom_events:read:exhibitor:admin` |

### Files

| API Endpoint | Granular Scopes |
|--------------|-----------------|
| [Initiate and complete the multipart file upload](/docs/api/rest/reference/event/methods/#operation/initiateAndCompleteAEventMultipartUpload.) | `zoom_events:write:file_upload`, `zoom_events:write:file_upload:admin` |
| [Upload multipart event files](/docs/api/rest/reference/event/methods/#operation/uploadMultipartEventFile) | `zoom_events:write:file_upload`, `zoom_events:write:file_upload:admin` |
| [Upload an event file](/docs/api/rest/reference/event/methods/#operation/uploadEventFile) | `zoom_events:write:file_upload`, `zoom_events:write:file_upload:admin` |

### Hubs

| API Endpoint | Granular Scopes |
|--------------|-----------------|
| [Create a new hub host](/docs/api/rest/reference/event/methods/#operation/createHubHost) | `zoom_events:write:hub_host`, `zoom_events:write:hub_host:admin` |
| [List hub hosts](/docs/api/rest/reference/event/methods/#operation/gethubhostList) | `zoom_events:read:list_hub_hosts`, `zoom_events:read:list_hub_hosts:admin` |
| [List hub videos](/docs/api/rest/reference/event/methods/#operation/ListHubVideos) | `zoom_events:read:list_hub_videos`, `zoom_events:read:list_hub_videos:admin` |
| [Remove hub host](/docs/api/rest/reference/event/methods/#operation/deleteHubHost) | `zoom_events:delete:hub_host`, `zoom_events:delete:hub_host:admin` |
| [List hubs](/docs/api/rest/reference/event/methods/#operation/getHubList) | `zoom_events:read:list_hubs`, `zoom_events:read:list_hubs:admin` |

### Registrants

| API Endpoint | Granular Scopes |
|--------------|-----------------|
| [List registrants](/docs/api/rest/reference/event/methods/#operation/getRegistrants) | `zoom_events:read:list_registrants`, `zoom_events:read:list_registrants:admin` |
| [List session attendees](/docs/api/rest/reference/event/methods/#operation/getSessionAttendeeList) | `zoom_events:read:list_session_attendees`, `zoom_events:read:list_session_attendees:admin` |

### Reports

| API Endpoint | Granular Scopes |
|--------------|-----------------|
| [Get VOD channel registration report](/docs/api/rest/reference/event/methods/#operation/VodChannelReigistration) | `zoom_events:read:vod_registrations`, `zoom_events:read:vod_registrations:admin` |
| [Get event survey report](/docs/api/rest/reference/event/methods/#operation/EventSurveyReportApi) | `zoom_events:read:list_session_surveys`, `zoom_events:read:list_session_surveys:admin` |
| [Get session attendance report](/docs/api/rest/reference/event/methods/#operation/SessionAttendanceReport) | `zoom_events:read:session_attendance`, `zoom_events:read:session_attendance:admin` |
| [Get chat transcripts report](/docs/api/rest/reference/event/methods/#operation/ChatTranscriptsReport) | `zoom_events:read:chat_transcripts`, `zoom_events:read:chat_transcripts:admin` |
| [Get custom report](/docs/api/rest/reference/event/methods/#operation/getCustomEventReport) | `zoom_events:read:custom_report`, `zoom_events:read:custom_report:admin` |
| [Get event registrations report](/docs/api/rest/reference/event/methods/#operation/EventRegistrationsReport) | `zoom_events:read:event_registration`, `zoom_events:read:event_registration:admin` |
| [Get event attendance (Live or Lobby) report](/docs/api/rest/reference/event/methods/#operation/EventAttendanceReport) | `zoom_events:read:event_attendance`, `zoom_events:read:event_attendance:admin` |

### Sessions

| API Endpoint | Granular Scopes |
|--------------|-----------------|
| [List sessions](/docs/api/rest/reference/event/methods/#operation/getEventSessionList) | `zoom_events:read:list_sessions`, `zoom_events:read:list_sessions:admin` |
| [List session reservations](/docs/api/rest/reference/event/methods/#operation/ListSessionReservations) | `zoom_events:read:list_session_reservations`, `zoom_events:read:list_session_reservations:admin` |
| [Add session reservations](/docs/api/rest/reference/event/methods/#operation/AddSessionReservations) | `zoom_events:write:session_reservations`, `zoom_events:write:session_reservations:admin` |
| [Update a session](/docs/api/rest/reference/event/methods/#operation/updateEventSession) | `zoom_events:update:session`, `zoom_events:update:session:admin` |
| [Get the session information](/docs/api/rest/reference/event/methods/#operation/getEventSessionInfo) | `zoom_events:read:session`, `zoom_events:read:session:admin` |
| [Create a session](/docs/api/rest/reference/event/methods/#operation/createEventSession) | `zoom_events:write:session`, `zoom_events:write:session:admin` |
| [List session polls](/docs/api/rest/reference/event/methods/#operation/getSessionPolls) | `zoom_events:read:list_session_polls`, `zoom_events:read:list_session_polls:admin` |
| [Get session livestream configuration](/docs/api/rest/reference/event/methods/#operation/getSessionLivestreamConfiguration) | `zoom_events:read:session_livestream_config`, `zoom_events:read:session_livestream_config:admin` |
| [Delete session reservations](/docs/api/rest/reference/event/methods/#operation/DeleteSessionReservations) | `zoom_events:delete:session_reservations`, `zoom_events:delete:session_reservations:admin` |
| [Update session livestream configuration](/docs/api/rest/reference/event/methods/#operation/UpdateSessionLivestreamConfiguration) | `zoom_events:update:session_livestream_config`, `zoom_events:update:session_livestream_config:admin` |
| [List session interpreters](/docs/api/rest/reference/event/methods/#operation/getSessionInterpreterList) | `zoom_events:read:list_session_interpreters`, `zoom_events:read:list_session_interpreters:admin` |
| [Delete a session](/docs/api/rest/reference/event/methods/#operation/deleteEventSession) | `zoom_events:delete:session`, `zoom_events:delete:session:admin` |
| [Create or update session polls](/docs/api/rest/reference/event/methods/#operation/updateSessionPolls) | `zoom_events:update:session_poll`, `zoom_events:update:session_poll:admin` |
| [Get ticket session join token by event ID and session ID](/docs/api/rest/reference/event/methods/#operation/getSessionJoinToken) | `zoom_events:read:session_token`, `zoom_events:read:session_token:admin` |
| [Create or update session interpreters](/docs/api/rest/reference/event/methods/#operation/updateSessionInterpreters) | `zoom_events:update:session_interpreter`, `zoom_events:update:session_interpreter:admin` |
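
To keep an app's scope list small, one option is to derive it from the operations the app actually calls. This sketch maps a few operation IDs from the Sessions table to their scopes. `SESSION_SCOPES` and `scopes_for` are hypothetical names, and it assumes an app needs only one variant per row (unsuffixed or `:admin`).

```python
# Subset of the Sessions table: operation ID -> unsuffixed scope.
SESSION_SCOPES = {
    "getEventSessionList": "zoom_events:read:list_sessions",
    "getEventSessionInfo": "zoom_events:read:session",
    "createEventSession": "zoom_events:write:session",
    "updateEventSession": "zoom_events:update:session",
    "updateSessionPolls": "zoom_events:update:session_poll",
}


def scopes_for(operations: list[str], admin: bool = False) -> list[str]:
    """Hypothetical helper: return the sorted, de-duplicated scopes to request."""
    # Assumption: one variant per row is enough, so pick a single suffix.
    suffix = ":admin" if admin else ""
    return sorted({SESSION_SCOPES[op] + suffix for op in operations})


print(scopes_for(["createEventSession", "getEventSessionList"], admin=True))
```

Listing sessions and reading a single session have different scopes in the table, so an app that does both would request both.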

### Speakers

| API Endpoint | Granular Scopes |
|--------------|-----------------|
| [List speakers](/docs/api/rest/reference/event/methods/#operation/getSpeakers) | `zoom_events:read:list_speakers`, `zoom_events:read:list_speakers:admin` |
| [Get a speaker](/docs/api/rest/reference/event/methods/#operation/getSpeaker) | `zoom_events:read:speaker`, `zoom_events:read:speaker:admin` |
| [Create a speaker](/docs/api/rest/reference/event/methods/#operation/createSpeaker) | `zoom_events:write:speaker`, `zoom_events:write:speaker:admin` |
| [Delete a speaker](/docs/api/rest/reference/event/methods/#operation/deleteSpeaker) | `zoom_events:delete:speaker`, `zoom_events:delete:speaker:admin` |
| [Update a speaker](/docs/api/rest/reference/event/methods/#operation/updateSpeaker) | `zoom_events:update:speaker`, `zoom_events:update:speaker:admin` |

### Ticket Types

| API Endpoint | Granular Scopes |
|--------------|-----------------|
| [List ticket types](/docs/api/rest/reference/event/methods/#operation/getEventTicketTypes) | `zoom_events:read:list_ticket_types`, `zoom_events:read:list_ticket_types:admin` |
| [Update registration questions for a ticket type](/docs/api/rest/reference/event/methods/#operation/updateRegistrationQuestionsForTicketType) | `zoom_events:update:registraion_question`, `zoom_events:update:registraion_question:admin` |
| [Delete a ticket type](/docs/api/rest/reference/event/methods/#operation/deleteEventTicketType) | `zoom_events:delete:ticket_type`, `zoom_events:delete:ticket_type:admin` |
| [Update a ticket type for an event](/docs/api/rest/reference/event/methods/#operation/updateTicketType) | `zoom_events:update:ticket_type`, `zoom_events:update:ticket_type:admin` |
| [List registration questions for a ticket type](/docs/api/rest/reference/event/methods/#operation/getRegistrationQuestionsForTicketType) | `zoom_events:read:list_registration_questions`, `zoom_events:read:list_registration_questions:admin` |
| [Create an event ticket type](/docs/api/rest/reference/event/methods/#operation/createTicketType) | `zoom_events:write:ticket_type`, `zoom_events:write:ticket_type:admin` |
| [Update registration questions for an event](/docs/api/rest/reference/event/methods/#operation/updateRegistrationQuestionsForEvent) | `zoom_events:update:registraion_question`, `zoom_events:update:registraion_question:admin` |
| [List registration questions for an event](/docs/api/rest/reference/event/methods/#operation/getRegistrationQuestionsForEvent) | `zoom_events:read:list_registration_questions`, `zoom_events:read:list_registration_questions:admin` |
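
Two rows in this table spell the resource `registraion_question`. Assuming scopes are matched as exact strings, a hand-typed "corrected" spelling would not match the listed value. This sketch checks a requested scope against the table and suggests the closest listed entry; `KNOWN_SCOPES` and `suggest_scope` are hypothetical names.

```python
import difflib
from typing import Optional

# Unsuffixed scopes copied verbatim from the Ticket Types table.
_BASE = [
    "zoom_events:read:list_ticket_types",
    "zoom_events:write:ticket_type",
    "zoom_events:update:ticket_type",
    "zoom_events:delete:ticket_type",
    "zoom_events:read:list_registration_questions",
    "zoom_events:update:registraion_question",
]
# Every row in this table also lists an ":admin" variant.
KNOWN_SCOPES = _BASE + [scope + ":admin" for scope in _BASE]


def suggest_scope(requested: str) -> Optional[str]:
    """Hypothetical helper: return the exact match, else the closest one, else None."""
    if requested in KNOWN_SCOPES:  # assumption: scopes are compared exactly
        return requested
    matches = difflib.get_close_matches(requested, KNOWN_SCOPES, n=1)
    return matches[0] if matches else None


print(suggest_scope("zoom_events:update:registration_question"))
```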

### Tickets

| API Endpoint | Granular Scopes |
|--------------|-----------------|
| [Update a ticket](/docs/api/rest/reference/event/methods/#operation/Updateticket) | `zoom_events:write:ticket`, `zoom_events:write:ticket:admin` |
| [Create tickets](/docs/api/rest/reference/event/methods/#operation/createTickets) | `zoom_events:write:ticket`, `zoom_events:write:ticket:admin` |
| [Get a ticket](/docs/api/rest/reference/event/methods/#operation/getTicketDetails) | `zoom_events:read:ticket`, `zoom_events:read:ticket:admin` |
| [Delete a ticket](/docs/api/rest/reference/event/methods/#operation/deleteTicket) | `zoom_events:delete:ticket`, `zoom_events:delete:ticket:admin` |
| [List tickets](/docs/api/rest/reference/event/methods/#operation/getTickets) | `zoom_events:read:list_tickets`, `zoom_events:read:list_tickets:admin` |

### Video On-Demand

| API Endpoint | Granular Scopes |
|--------------|-----------------|
| [VOD channel actions](/docs/api/rest/reference/event/methods/#operation/vodChannelActions) | `zoom_events:update:vod_channel`, `zoom_events:update:vod_channel:admin` |
| [List VOD channel videos](/docs/api/rest/reference/event/methods/#operation/ListVODChannelVideos) | `zoom_events:read:list_vod_channel_videos`, `zoom_events:read:list_vod_channel_videos:admin` |
| [Delete VOD channel](/docs/api/rest/reference/event/methods/#operation/DeleteVODChannel) | `zoom_events:delete:vod_channel`, `zoom_events:delete:vod_channel:admin` |
| [Create VOD channel](/docs/api/rest/reference/event/methods/#operation/createVodChannel) | `zoom_events:write:vod_channel`, `zoom_events:write:vod_channel:admin` |
| [Delete VOD channel video](/docs/api/rest/reference/event/methods/#operation/DeleteVODChannelVideo) | `zoom_events:delete:vod_channel_videos`, `zoom_events:delete:vod_channel_videos:admin` |
| [Update VOD channel](/docs/api/rest/reference/event/methods/#operation/UpdateVideoChannel) | `zoom_events:update:vod_channel`, `zoom_events:update:vod_channel:admin` |
| [Get VOD channel details](/docs/api/rest/reference/event/methods/#operation/getVODChannelDetail) | `zoom_events:read:vod_channel`, `zoom_events:read:vod_channel:admin` |
| [List channels](/docs/api/rest/reference/event/methods/#operation/getVODChannels) | `zoom_events:read:list_all_vod_channels`, `zoom_events:read:list_all_vod_channels:admin` |
| [Add VOD channel videos](/docs/api/rest/reference/event/methods/#operation/AddVODChannelVideos) | `zoom_events:write:vod_channel_videos`, `zoom_events:write:vod_channel_videos:admin` |

### Video On-Demand Registrations

| API Endpoint | Granular Scopes |
|--------------|-----------------|
| [List VOD registrations](/docs/api/rest/reference/event/methods/#operation/ListVODRegistration) | `zoom_events:read:vod_registrations`, `zoom_events:read:vod_registrations:admin` |
| [Get VOD registration questions](/docs/api/rest/reference/event/methods/#operation/getRegistrationQuestionsForVODChannel) | `zoom_events:read:vod_registration_questions`, `zoom_events:read:vod_registration_questions:admin` |
| [Update VOD channel registration questions](/docs/api/rest/reference/event/methods/#operation/updateRegistrationQuestionsForVODchannel) | `zoom_events:update:vod_registration_questions`, `zoom_events:update:vod_registration_questions:admin` |
| [VOD channel registration](/docs/api/rest/reference/event/methods/#operation/VODTicketRegistration) | `zoom_events:write:vod_registration`, `zoom_events:write:vod_registration:admin` |

## Zoom Mail


### Drafts

| API Endpoint | Granular Scopes |
|--------------|-----------------|
| [Update the specified draft email](/docs/api/rest/reference/zoom-mail/methods/#operation/update_draft_email) | `email:update:draft`, `email:update:draft:admin` |
| [List emails from the draft folder](/docs/api/rest/reference/zoom-mail/methods/#operation/list_draft_emails) | `email:read:list_drafts`, `email:read:list_drafts:admin` |
| [Get the specified draft email](/docs/api/rest/reference/zoom-mail/methods/#operation/get_draft_email) | `email:read:draft`, `email:read:draft:admin` |
| [Send out a draft email](/docs/api/rest/reference/zoom-mail/methods/#operation/send_draft_email) | `email:write:send_draft`, `email:write:send_draft:admin` |
| [Delete an existing draft email](/docs/api/rest/reference/zoom-mail/methods/#operation/delete_draft_email) | `email:delete:draft`, `email:delete:draft:admin` |
| [Create a new draft email](/docs/api/rest/reference/zoom-mail/methods/#operation/create_draft_email) | `email:write:draft`, `email:write:draft:admin` |
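
Creating a draft and sending it are separate rows with separate scopes, so a "create then send" flow touches two rows. This sketch checks a token's granted scopes before starting that flow. It assumes the granted scopes arrive as a space-separated string (the OAuth 2.0 `scope` format) and that any one scope in a row is sufficient; `DRAFT_FLOW` and `unmet_operations` are hypothetical names.

```python
# Operation ID -> scopes listed for it in the Drafts table.
DRAFT_FLOW = {
    "create_draft_email": {"email:write:draft", "email:write:draft:admin"},
    "send_draft_email": {"email:write:send_draft", "email:write:send_draft:admin"},
}


def unmet_operations(granted: str, flow: dict[str, set[str]]) -> list[str]:
    """Hypothetical helper: list operations with none of their scopes granted."""
    held = set(granted.split())  # assumption: space-separated scope string
    # Assumption: holding any one scope from the row satisfies the operation.
    return [op for op, accepted in flow.items() if not held & accepted]


print(unmet_operations("email:write:draft email:read:draft", DRAFT_FLOW))
```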

### History

| API Endpoint | Granular Scopes |
|--------------|-----------------|
| [List history of events for the mailbox](/docs/api/rest/reference/zoom-mail/methods/#operation/list_mailbox_history) | `email:read:history`, `email:read:history:admin` |

### Labels

| API Endpoint | Granular Scopes |
|--------------|-----------------|
| [Get the specified label in the mailbox](/docs/api/rest/reference/zoom-mail/methods/#operation/get_label_in_mailbox) | `email:read:label`, `email:read:label:admin` |
| [Update the specified label in the mailbox](/docs/api/rest/reference/zoom-mail/methods/#operation/update_label_in_mailbox) | `email:update:label`, `email:update:label:admin` |
| [List labels in the mailbox](/docs/api/rest/reference/zoom-mail/methods/#operation/list_labels_in_mailbox) | `email:read:list_labels`, `email:read:list_labels:admin` |
| [Create a new label in the mailbox](/docs/api/rest/reference/zoom-mail/methods/#operation/create_label_in_mailbox) | `email:write:label`, `email:write:label:admin` |
| [Delete an existing label from the mailbox](/docs/api/rest/reference/zoom-mail/methods/#operation/delete_label_from_mailbox) | `email:delete:label`, `email:delete:label:admin` |
| [Patch the specified label in the mailbox](/docs/api/rest/reference/zoom-mail/methods/#operation/patch_label_in_mailbox) | `email:update:label`, `email:update:label:admin` |

### Mailbox

| API Endpoint | Granular Scopes |
|--------------|-----------------|
| [Get the mailbox profile](/docs/api/rest/reference/zoom-mail/methods/#operation/get_mailbox_profile) | `email:read:profile`, `email:read:profile:admin` |

### Messages

| API Endpoint | Granular Scopes |
|--------------|-----------------|
| [Delete an existing email](/docs/api/rest/reference/zoom-mail/methods/#operation/delete_email) | `email:delete:msg`, `email:delete:msg:admin` |
| [Move the specified email to the TRASH folder](/docs/api/rest/reference/zoom-mail/methods/#operation/trash_email) | `email:write:trash_msg`, `email:write:trash_msg:admin` |
| [Move the specified email out of the TRASH folder](/docs/api/rest/reference/zoom-mail/methods/#operation/untrash_email) | `email:write:untrash_msg`, `email:write:untrash_msg:admin` |
| [Update the specified email](/docs/api/rest/reference/zoom-mail/methods/#operation/update_email) | `email:write:modify_msg`, `email:write:modify_msg:admin` |
| [List emails from the mailbox](/docs/api/rest/reference/zoom-mail/methods/#operation/list_emails) | `email:read:list_msgs`, `email:read:list_msgs:admin` |
| [Send out an email](/docs/api/rest/reference/zoom-mail/methods/#operation/send_email) | `email:write:send_msg`, `email:write:send_msg:admin` |
| [Batch delete the specified emails](/docs/api/rest/reference/zoom-mail/methods/#operation/batch_delete_emails) | `email:write:batch_delete_msgs`, `email:write:batch_delete_msgs:admin` |
| [Batch modify the specified emails](/docs/api/rest/reference/zoom-mail/methods/#operation/batch_modify_emails) | `email:write:batch_modify_msgs`, `email:write:batch_modify_msgs:admin` |
| [Create a new email](/docs/api/rest/reference/zoom-mail/methods/#operation/create_email) | `email:write:msg`, `email:write:msg:admin` |
| [Get the specified email](/docs/api/rest/reference/zoom-mail/methods/#operation/get_email) | `email:read:msg`, `email:read:msg:admin` |
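
The action segment alone does not identify every operation that removes mail: batch delete and trash are listed under `write`, not `delete`. This sketch flags such scopes when reviewing a scope list. `removes_mail` is a hypothetical helper, and its name-based rule is a heuristic fitted to the Messages table, not a Zoom classification.

```python
def removes_mail(scope: str) -> bool:
    """Hypothetical heuristic: True if the scope looks like it deletes or trashes mail."""
    _, action, resource = scope.split(":")[:3]  # drop any ":admin" suffix
    return (
        action == "delete"                # e.g. email:delete:msg
        or "delete" in resource           # e.g. batch_delete_msgs
        or resource.startswith("trash_")  # matches trash_msg, not untrash_msg
    )


requested = [
    "email:read:msg",
    "email:write:untrash_msg",
    "email:write:batch_delete_msgs:admin",
]
print([scope for scope in requested if removes_mail(scope)])
```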

### Messages.Attachments

| API Endpoint | Granular Scopes |
|--------------|-----------------|
| [Get the specified attachment for an email](/docs/api/rest/reference/zoom-mail/methods/#operation/get_email_attachment) | `email:read:attachment`, `email:read:attachment:admin` |

### Settings

| API Endpoint | Granular Scopes |
|--------------|-----------------|
| [Update mailbox vacation response setting](/docs/api/rest/reference/zoom-mail/methods/#operation/update_mailbox_vacation_response_setting) | `email:update:setting_vacation`, `email:update:setting_vacation:admin` |
| [Get mailbox vacation response setting](/docs/api/rest/reference/zoom-mail/methods/#operation/get_mail_vacation_response_setting) | `email:read:setting_vacation`, `email:read:setting_vacation:admin` |

### Settings.Delegates

| API Endpoint | Granular Scopes |
|--------------|-----------------|
| [Revoke an existing delegate's access to the mailbox](/docs/api/rest/reference/zoom-mail/methods/#operation/revoke_mailbox_delegate) | `email:delete:setting_delegate`, `email:delete:setting_delegate:admin` |
| [List delegates on the mailbox](/docs/api/rest/reference/zoom-mail/methods/#operation/list_mailbox_delegates) | `email:read:list_setting_delegates`, `email:read:list_setting_delegates:admin` |
| [Grant a new delegate access to the mailbox](/docs/api/rest/reference/zoom-mail/methods/#operation/grant_mailbox_delegate) | `email:write:setting_delegate`, `email:write:setting_delegate:admin` |
| [Get the specified delegate on the mailbox](/docs/api/rest/reference/zoom-mail/methods/#operation/get_mailbox_delegate) | `email:read:setting_delegate`, `email:read:setting_delegate:admin` |

### Settings.Filters

| API Endpoint | Granular Scopes |
|--------------|-----------------|
| [Get the specified email filter](/docs/api/rest/reference/zoom-mail/methods/#operation/get_email_filter) | `email:read:setting_filter`, `email:read:setting_filter:admin` |
| [Delete the specified email filter](/docs/api/rest/reference/zoom-mail/methods/#operation/delete_email_filter) | `email:delete:setting_filter`, `email:delete:setting_filter:admin` |
| [Create an email filter](/docs/api/rest/reference/zoom-mail/methods/#operation/create_email_filter) | `email:write:setting_filter`, `email:write:setting_filter:admin` |
| [List email filters](/docs/api/rest/reference/zoom-mail/methods/#operation/list_email_filters) | `email:read:list_setting_filters`, `email:read:list_setting_filters:admin` |

### Threads

| API Endpoint | Granular Scopes |
|--------------|-----------------|
| [Delete an existing email thread](/docs/api/rest/reference/zoom-mail/methods/#operation/delete_email_thread) | `email:delete:thread`, `email:delete:thread:admin` |
| [Get the specified email thread](/docs/api/rest/reference/zoom-mail/methods/#operation/get_email_thread) | `email:read:thread`, `email:read:thread:admin` |
| [Move the specified thread out of the TRASH folder](/docs/api/rest/reference/zoom-mail/methods/#operation/untrash_email_thread) | `email:write:untrash_thread`, `email:write:untrash_thread:admin` |
| [Move the specified thread to the TRASH folder](/docs/api/rest/reference/zoom-mail/methods/#operation/trash_email_thread) | `email:write:trash_thread`, `email:write:trash_thread:admin` |
| [List email threads from the mailbox](/docs/api/rest/reference/zoom-mail/methods/#operation/list_email_threads) | `email:read:list_threads`, `email:read:list_threads:admin` |
| [Update the specified thread](/docs/api/rest/reference/zoom-mail/methods/#operation/update_email_thread) | `email:write:thread`, `email:write:thread:admin` |

## Zoom Meeting


### Archiving

| API Endpoint | Granular Scopes |
|--------------|-----------------|
| [Get a meeting's archived files](/docs/api/rest/reference/zoom-api/methods/#operation/getArchivedFiles) | `archiving:read:archived_files:admin`, `archiving:read:archived_files` |
| [List archived files](/docs/api/rest/reference/zoom-api/methods/#operation/listArchivedFiles) | `archiving:read:list_archived_files:admin`, `archiving:read:list_archived_files:master` |
| [List archived files](/docs/api/rest/reference/zoom-api/ma/#operation/listArchivedFiles) | `archiving:read:list_archived_files:master` |
| [Get archived file statistics](/docs/api/rest/reference/zoom-api/methods/#operation/getArchivedFileStatistics) | `archiving:read:archived_file_statistics:admin` |
| [Get a meeting's archive token for local archiving](/docs/api/rest/reference/zoom-api/methods/#operation/meetingLocalArchivingArchiveToken) | `meeting:read:local_archiving_token:admin` |
| [Update an archived file's auto-delete status](/docs/api/rest/reference/zoom-api/methods/#operation/updateArchivedFile) | `archiving:update:archived_file_auto_delete_status`, `archiving:update:archived_file_auto_delete_status:admin` |
| [Delete a meeting's archived files](/docs/api/rest/reference/zoom-api/methods/#operation/deleteArchivedFiles) | `archiving:delete:archived_files:admin` |

### Cloud Recording

| API Endpoint | Granular Scopes |
|--------------|-----------------|
| [Get a meeting or webinar recording's analytics details](/docs/api/rest/reference/zoom-api/methods/#operation/analytics_details) | `cloud_recording:read:recording_analytics_details`, `cloud_recording:read:recording_analytics_details:master`, `cloud_recording:read:recording_analytics_details:admin` |
| [Get a meeting or webinar recording's analytics details](/docs/api/rest/reference/zoom-api/ma/#operation/analytics_details) | `cloud_recording:read:recording_analytics_details:master` |
| [Get a meeting transcript](/docs/api/rest/reference/zoom-api/methods/#operation/GetMeetingTranscript) | `cloud_recording:read:meeting_transcript`, `cloud_recording:read:meeting_transcript:admin` |
| [Recover meeting recordings](/docs/api/rest/reference/zoom-api/methods/#operation/recordingStatusUpdate) | `cloud_recording:update:recover_meeting_recordings`, `cloud_recording:update:recover_meeting_recordings:master`, `cloud_recording:update:recover_meeting_recordings:admin` |
| [Recover meeting recordings](/docs/api/rest/reference/zoom-api/ma/#operation/recordingStatusUpdate) | `cloud_recording:update:recover_meeting_recordings:master` |
| [Get meeting recording settings](/docs/api/rest/reference/zoom-api/methods/#operation/recordingSettingUpdate) | `cloud_recording:read:recording_settings`, `cloud_recording:read:recording_settings:admin`, `cloud_recording:read:recording_settings:master` |
| [Get meeting recording settings](/docs/api/rest/reference/zoom-api/ma/#operation/recordingSettingUpdate) | `cloud_recording:read:recording_settings:master` |
| [Get registration questions](/docs/api/rest/reference/zoom-api/methods/#operation/recordingRegistrantsQuestionsGet) | `cloud_recording:read:registration_questions`, `cloud_recording:read:registration_questions:master`, `cloud_recording:read:registration_questions:admin` |
| [Get registration questions](/docs/api/rest/reference/zoom-api/ma/#operation/recordingRegistrantsQuestionsGet) | `cloud_recording:read:registration_questions:master` |
| [Create a recording registrant](/docs/api/rest/reference/zoom-api/methods/#operation/meetingRecordingRegistrantCreate) | `cloud_recording:write:recording_registrant`, `cloud_recording:write:recording_registrant:master`, `cloud_recording:write:recording_registrant:admin` |
| [Create a recording registrant](/docs/api/rest/reference/zoom-api/ma/#operation/meetingRecordingRegistrantCreate) | `cloud_recording:write:recording_registrant:master` |
| [List an account's recordings](/docs/api/rest/reference/zoom-api/ma/#operation/ListRecordingsOfAnAccount) | `cloud_recording:read:list_account_recordings:master`, `cloud_recording:read:list_account_recordings:admin` |
| [List all recordings](/docs/api/rest/reference/zoom-api/methods/#operation/recordingsList) | `cloud_recording:read:list_user_recordings`, `cloud_recording:read:list_user_recordings:master`, `cloud_recording:read:list_user_recordings:admin` |
| [List all recordings](/docs/api/rest/reference/zoom-api/ma/#operation/recordingsList) | `cloud_recording:read:list_user_recordings:master` |
| [Update a registrant's status](/docs/api/rest/reference/zoom-api/methods/#operation/meetingRecordingRegistrantStatus) | `cloud_recording:update:registrant_status`, `cloud_recording:update:registrant_status:master`, `cloud_recording:update:registrant_status:admin` |
| [Update a registrant's status](/docs/api/rest/reference/zoom-api/ma/#operation/meetingRecordingRegistrantStatus) | `cloud_recording:update:registrant_status:master` |
| [Get a meeting or webinar recording's analytics summary](/docs/api/rest/reference/zoom-api/methods/#operation/analytics_summary) | `cloud_recording:read:recording_analytics_summary`, `cloud_recording:read:recording_analytics_summary:master`, `cloud_recording:read:recording_analytics_summary:admin` |
| [Get a meeting or webinar recording's analytics summary](/docs/api/rest/reference/zoom-api/ma/#operation/analytics_summary) | `cloud_recording:read:recording_analytics_summary:master` |
| [Recover a single recording](/docs/api/rest/reference/zoom-api/methods/#operation/recordingStatusUpdateOne) | `cloud_recording:update:recover_single_recording`, `cloud_recording:update:recover_single_recording:master`, `cloud_recording:update:recover_single_recording:admin` |
| [Recover a single recording](/docs/api/rest/reference/zoom-api/ma/#operation/recordingStatusUpdateOne) | `cloud_recording:update:recover_single_recording:master` |
| [List recording registrants](/docs/api/rest/reference/zoom-api/methods/#operation/meetingRecordingRegistrants) | `cloud_recording:read:list_recording_registrants`, `cloud_recording:read:list_recording_registrants:admin`, `cloud_recording:read:list_recording_registrants:master` |
| [List recording registrants](/docs/api/rest/reference/zoom-api/ma/#operation/meetingRecordingRegistrants) | `cloud_recording:read:list_recording_registrants:master` |
| [Delete a recording file for a meeting or webinar](/docs/api/rest/reference/zoom-api/methods/#operation/recordingDeleteOne) | `cloud_recording:delete:recording_file`, `cloud_recording:delete:recording_file:admin`, `cloud_recording:delete:recording_file:master` |
| [Delete a recording file for a meeting or webinar](/docs/api/rest/reference/zoom-api/ma/#operation/recordingDeleteOne) | `cloud_recording:delete:recording_file:master` |
| [Delete meeting or webinar recordings](/docs/api/rest/reference/zoom-api/methods/#operation/recordingDelete) | `cloud_recording:delete:meeting_recording`, `cloud_recording:delete:meeting_recording:admin`, `cloud_recording:delete:meeting_recording:master` |
| [Delete meeting or webinar recordings](/docs/api/rest/reference/zoom-api/ma/#operation/recordingDelete) | `cloud_recording:delete:meeting_recording:master` |
| [Update meeting recording settings](/docs/api/rest/reference/zoom-api/methods/#operation/recordingSettingsUpdate) | `cloud_recording:update:recording_settings`, `cloud_recording:update:recording_settings:master`, `cloud_recording:update:recording_settings:admin` |
| [Update meeting recording settings](/docs/api/rest/reference/zoom-api/ma/#operation/recordingSettingsUpdate) | `cloud_recording:update:recording_settings:master` |
| [Get meeting recordings](/docs/api/rest/reference/zoom-api/methods/#operation/recordingGet) | `cloud_recording:read:list_recording_files:admin`, `cloud_recording:read:list_recording_files`, `cloud_recording:read:list_recording_files:master` |
| [Get meeting recordings](/docs/api/rest/reference/zoom-api/ma/#operation/recordingGet) | `cloud_recording:read:list_recording_files:master` |
| [Update registration questions](/docs/api/rest/reference/zoom-api/methods/#operation/recordingRegistrantQuestionUpdate) | `cloud_recording:update:registration_questions:admin`, `cloud_recording:update:registration_questions`, `cloud_recording:update:registration_questions:master` |
| [Update registration questions](/docs/api/rest/reference/zoom-api/ma/#operation/recordingRegistrantQuestionUpdate) | `cloud_recording:update:registration_questions:master` |
| [Delete a meeting or webinar transcript](/docs/api/rest/reference/zoom-api/methods/#operation/DeleteMeetingTranscript) | `cloud_recording:delete:meeting_transcript`, `cloud_recording:delete:meeting_transcript:admin` |
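
Many endpoints appear twice here, once with a `/methods/` link and once with an `/ma/` link, and the two rows list different scopes. This sketch parses table rows into a lookup keyed by operation ID and link type so the rows stay distinct. Reading `ma` as the master-account reference is an assumption based on the `:master` scopes; `ROW` and `index_rows` are hypothetical names.

```python
import re

# Matches a row shaped like: | [name](url) | scope list |
ROW = re.compile(r"^\|\s*\[[^\]]+\]\((?P<url>[^)]+)\)\s*\|(?P<scopes>.+)\|\s*$")


def index_rows(markdown: str) -> dict[tuple[str, str], list[str]]:
    """Hypothetical helper: map (operation ID, link type) to the listed scopes."""
    index = {}
    for line in markdown.splitlines():
        match = ROW.match(line)
        if not match:
            continue  # skip headers, separators, and blank lines
        url = match["url"]
        operation = url.split("#operation/", 1)[1]
        # Assumption: "/ma/" marks the master-account reference.
        variant = "ma" if "/ma/" in url else "methods"
        index[(operation, variant)] = re.findall(r"`([^`]+)`", match["scopes"])
    return index


TABLE = """| API Endpoint | Granular Scopes |
| [Get a meeting transcript](/docs/api/rest/reference/zoom-api/methods/#operation/GetMeetingTranscript) | `cloud_recording:read:meeting_transcript`, `cloud_recording:read:meeting_transcript:admin` |
| [List all recordings](/docs/api/rest/reference/zoom-api/ma/#operation/recordingsList) | `cloud_recording:read:list_user_recordings:master` |"""

print(index_rows(TABLE)[("recordingsList", "ma")])
```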

### Devices

| API Endpoint | Granular Scopes |
|--------------|-----------------|
| [Upgrade ZPA firmware or app](/docs/api/rest/reference/zoom-api/methods/#operation/UpgradeZpas/app) | `device:write:zpa_os_app:admin`, `device:write:zpa_os_app:master` |
| [Get ZPA version info](/docs/api/rest/reference/zoom-api/methods/#operation/GetZpaVersioninfo) | `device:read:list_zpa_versions:admin`, `device:read:list_zpa_versions:master` |
| [Assign a device to a user or common area](/docs/api/rest/reference/zoom-api/methods/#operation/Assigndevicetoauser/commonarea) | `device:write:zpa_device:admin`, `device:write:zpa_device:master` |
| [Delete ZPA device by vendor and MAC address](/docs/api/rest/reference/zoom-api/methods/#operation/DeleteZpaDeviceByVendorAndMacAddress) | `device:delete:zpa_device:admin`, `device:delete:zpa_device:master` |
| [Get ZDM group info](/docs/api/rest/reference/zoom-api/methods/#operation/Getzdmgroupinfo) | `device:read:list_groups:admin`, `device:read:list_groups:master` |
| [Assign a device to a group](/docs/api/rest/reference/zoom-api/methods/#operation/assginGroup) | `device:write:group:admin`, `device:write:group:master` |
| [Get Zoom Phone Appliance settings by user ID](/docs/api/rest/reference/zoom-api/methods/#operation/GetZpaDeviceListProfileSettingOfaUser) | `device:read:user_setting:admin`, `device:read:user_setting:master` |
| [Change device association](/docs/api/rest/reference/zoom-api/methods/#operation/changeDeviceAssociation) | `device:update:zdm_device_assignment:admin` |
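
Every scope in the Devices table carries an `:admin` or `:master` suffix, and one row lists only `:admin`. This sketch finds the suffixes shared by a set of operations, which may help when an app wants to request scopes at a single level. `DEVICE_SCOPES` and `common_levels` are hypothetical names; operation IDs and scopes are copied from the table.

```python
# Subset of the Devices table; "assginGroup" is spelled as in the link anchor.
DEVICE_SCOPES = {
    "Getzdmgroupinfo": [
        "device:read:list_groups:admin",
        "device:read:list_groups:master",
    ],
    "assginGroup": ["device:write:group:admin", "device:write:group:master"],
    "changeDeviceAssociation": ["device:update:zdm_device_assignment:admin"],
}


def common_levels(operations: list[str]) -> set[str]:
    """Hypothetical helper: return the suffixes listed for every given operation."""
    # The last segment is the level because all scopes in this table are suffixed.
    per_operation = [
        {scope.rsplit(":", 1)[1] for scope in DEVICE_SCOPES[op]}
        for op in operations
    ]
    return set.intersection(*per_operation) if per_operation else set()


print(common_levels(["assginGroup", "changeDeviceAssociation"]))
```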

### H.323 Devices

| API Endpoint | Granular Scopes |
|--------------|-----------------|
| [Create an H.323/SIP device](/docs/api/rest/reference/zoom-api/methods/#operation/deviceCreate) | `h323_device:write:device:admin` |
| [Delete an H.323/SIP device](/docs/api/rest/reference/zoom-api/methods/#operation/deviceDelete) | `h323_device:delete:device:admin` |
| [Update an H.323/SIP device](/docs/api/rest/reference/zoom-api/methods/#operation/deviceUpdate) | `h323_device:update:device:admin` |
| [List all H.323/SIP devices](/docs/api/rest/reference/zoom-api/methods/#operation/deviceList) | `h323_device:read:list_devices:admin` |

### In-Meeting Apps

| API Endpoint | Granular Scopes |
|--------------|-----------------|
| [Add a meeting app](/docs/api/rest/reference/zoom-api/methods/#operation/meetingAppAdd) | `meeting:write:open_app`, `meeting:write:open_app:admin` |
| [Delete a meeting app](/docs/api/rest/reference/zoom-api/methods/#operation/meetingAppDelete) | `meeting:delete:open_app`, `meeting:delete:open_app:admin` |

### In-Meeting Features

| API Endpoint | Granular Scopes |
|--------------|-----------------|
| [Get a meeting's join token for local recording](/docs/api/rest/reference/zoom-api/methods/#operation/meetingLocalRecordingJoinToken) | `meeting:read:local_recording_token`, `meeting:read:local_recording_token:admin` |
| [Use in-meeting controls](/docs/api/rest/reference/zoom-api/methods/#operation/inMeetingControl) | `meeting:update:in_meeting_controls`, `meeting:update:in_meeting_controls:admin` |
| [Use in-meeting controls](/docs/api/rest/reference/zoom-api/ma/#operation/inMeetingControl) | `meeting:update:in_meeting_controls:master` |
| [Update a live meeting message](/docs/api/rest/reference/zoom-api/methods/#operation/updateMeetingChatMessageById) | `meeting:update:live_meeting_chat_message`, `meeting:update:live_meeting_chat_message:admin` |
| [Get a meeting's token](/docs/api/rest/reference/zoom-api/methods/#operation/meetingToken) | `meeting:read:token`, `meeting:read:token:admin` |
| [Get a meeting's token](/docs/api/rest/reference/zoom-api/ma/#operation/meetingToken) | `meeting:read:token:master` |
| [Delete a live meeting message](/docs/api/rest/reference/zoom-api/methods/#operation/deleteMeetingChatMessageById) | `meeting:delete:live_meeting_chat_message`, `meeting:delete:live_meeting_chat_message:admin` |

### Invitation & Registration

| API Endpoint | Granular Scopes |
|--------------|-----------------|
| [Delete a meeting registrant](/docs/api/rest/reference/zoom-api/methods/#operation/meetingregistrantdelete) | `meeting:delete:registrant`, `meeting:delete:registrant:admin` |
| [Delete a meeting registrant](/docs/api/rest/reference/zoom-api/ma/#operation/meetingregistrantdelete) | `meeting:delete:registrant:master` |
| [Perform batch registration](/docs/api/rest/reference/zoom-api/methods/#operation/addBatchRegistrants) | `meeting:write:batch_registrants`, `meeting:write:batch_registrants:admin` |
| [Perform batch registration](/docs/api/rest/reference/zoom-api/ma/#operation/addBatchRegistrants) | `meeting:write:batch_registrants:master` |
| [Get meeting invitation](/docs/api/rest/reference/zoom-api/methods/#operation/meetingInvitation) | `meeting:read:invitation`, `meeting:read:invitation:admin` |
| [Get meeting invitation](/docs/api/rest/reference/zoom-api/ma/#operation/meetingInvitation) | `meeting:read:invitation:master` |
| [Add a meeting registrant](/docs/api/rest/reference/zoom-api/methods/#operation/meetingRegistrantCreate) | `meeting:write:registrant`, `meeting:write:registrant:admin` |
| [Add a meeting registrant](/docs/api/rest/reference/zoom-api/ma/#operation/meetingRegistrantCreate) | `meeting:write:registrant:master` |
| [Update registration questions](/docs/api/rest/reference/zoom-api/methods/#operation/meetingRegistrantQuestionUpdate) | `meeting:update:registration_question`, `meeting:update:registration_question:admin` |
| [Update registration questions](/docs/api/rest/reference/zoom-api/ma/#operation/meetingRegistrantQuestionUpdate) | `meeting:update:registration_question:master` |
| [Update a registrant's status](/docs/api/rest/reference/zoom-api/methods/#operation/meetingRegistrantStatus) | `meeting:update:registrant_status`, `meeting:update:registrant_status:admin` |
| [Update a registrant's status](/docs/api/rest/reference/zoom-api/ma/#operation/meetingRegistrantStatus) | `meeting:update:registrant_status:master` |
| [Create a meeting's invite links](/docs/api/rest/reference/zoom-api/methods/#operation/meetingInviteLinksCreate) | `meeting:write:invite_links`, `meeting:write:invite_links:admin` |
| [Create a meeting's invite links](/docs/api/rest/reference/zoom-api/ma/#operation/meetingInviteLinksCreate) | `meeting:write:invite_links:master` |
| [List meeting registrants](/docs/api/rest/reference/zoom-api/methods/#operation/meetingRegistrants) | `meeting:read:list_registrants`, `meeting:read:list_registrants:admin` |
| [List meeting registrants](/docs/api/rest/reference/zoom-api/ma/#operation/meetingRegistrants) | `meeting:read:list_registrants:master` |
| [List registration questions](/docs/api/rest/reference/zoom-api/methods/#operation/meetingRegistrantsQuestionsGet) | `meeting:read:list_registration_questions`, `meeting:read:list_registration_questions:admin` |
| [Get a meeting registrant](/docs/api/rest/reference/zoom-api/methods/#operation/meetingRegistrantGet) | `meeting:read:registrant`, `meeting:read:registrant:admin` |
| [Get a meeting registrant](/docs/api/rest/reference/zoom-api/ma/#operation/meetingRegistrantGet) | `meeting:read:registrant:master` |
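
A minimal sketch of checking a token against the registration rows above before calling an endpoint. It assumes that any one scope listed in a row is sufficient and that granted scopes arrive as a space-delimited string, as in OAuth 2.0. The names `ACCEPTED_SCOPES` and `can_call` are hypothetical.

```python
# Hypothetical lookup: keys are operation IDs from the link anchors,
# values are the non-master scopes listed in the table.
ACCEPTED_SCOPES = {
    "meetingRegistrantCreate": {
        "meeting:write:registrant",
        "meeting:write:registrant:admin",
    },
    "meetingRegistrants": {
        "meeting:read:list_registrants",
        "meeting:read:list_registrants:admin",
    },
    "meetingRegistrantStatus": {
        "meeting:update:registrant_status",
        "meeting:update:registrant_status:admin",
    },
}


def can_call(operation_id: str, granted_scope: str) -> bool:
    """Hypothetical helper: True if any accepted scope was granted."""
    # Assumption: granted_scope is space-delimited.
    granted = set(granted_scope.split())
    # Assumption: one matching scope from the row is enough.
    return not ACCEPTED_SCOPES[operation_id].isdisjoint(granted)


token_scope = "meeting:write:registrant meeting:read:list_registrants:admin"
print(can_call("meetingRegistrantCreate", token_scope))  # True
print(can_call("meetingRegistrantStatus", token_scope))  # False
```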

### Live Streaming

| API Endpoint | Granular Scopes |
|--------------|-----------------|
| [Update a livestream](/docs/api/rest/reference/zoom-api/methods/#operation/meetingLiveStreamUpdate) | `meeting:update:livestream`, `meeting:update:livestream:admin` |
| [Update a livestream](/docs/api/rest/reference/zoom-api/ma/#operation/meetingLiveStreamUpdate) | `meeting:update:livestream:master` |
| [Update livestream status](/docs/api/rest/reference/zoom-api/methods/#operation/meetingLiveStreamStatusUpdate) | `meeting:update:livestream_status`, `meeting:update:livestream_status:admin` |
| [Update livestream status](/docs/api/rest/reference/zoom-api/ma/#operation/meetingLiveStreamStatusUpdate) | `meeting:update:livestream_status:master` |
| [Get livestream details](/docs/api/rest/reference/zoom-api/methods/#operation/getMeetingLiveStreamDetails) | `meeting:read:livestream`, `meeting:read:livestream:admin` |
| [Get livestream details](/docs/api/rest/reference/zoom-api/ma/#operation/getMeetingLiveStreamDetails) | `meeting:read:livestream:master` |
| [Get a meeting's join token for live streaming](/docs/api/rest/reference/zoom-api/methods/#operation/meetingLiveStreamingJoinToken) | `meeting:read:live_streaming_token`, `meeting:read:live_streaming_token:admin` |
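
Configuring a livestream and changing its status are separate rows with separate scopes, so a "configure, then start" flow would need both. The sketch below builds the two requests without sending them and pairs each with its user-level scope. The base URL, paths, HTTP method, and body fields are assumptions to verify against the linked reference; the helper names are hypothetical.

```python
import json
from urllib.request import Request

API_BASE = "https://api.zoom.us/v2"  # assumption: REST API base URL


def patch_request(path: str, body: dict, token: str) -> Request:
    """Hypothetical helper: build a JSON PATCH request without sending it."""
    return Request(
        API_BASE + path,
        data=json.dumps(body).encode("utf-8"),
        method="PATCH",
        headers={
            "Authorization": f"Bearer {token}",
            "Content-Type": "application/json",
        },
    )


def livestream_steps(meeting_id, stream_url, stream_key, page_url, token):
    """Hypothetical helper: return (scope, request) pairs in call order."""
    base = f"/meetings/{meeting_id}/livestream"  # assumption: endpoint path
    # Assumption: body field names and the "start" action value.
    config = {"stream_url": stream_url, "stream_key": stream_key, "page_url": page_url}
    return [
        ("meeting:update:livestream", patch_request(base, config, token)),
        (
            "meeting:update:livestream_status",
            patch_request(base + "/status", {"action": "start"}, token),
        ),
    ]


# Placeholder values only.
steps = livestream_steps(123, "rtmp://example.com/live", "KEY", "https://example.com", "TOKEN")
for scope, request in steps:
    print(scope, request.get_method(), request.full_url)
```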

### Meetings

| API Endpoint | Granular Scopes |
|--------------|-----------------|
| [List past meeting instances](/docs/api/rest/reference/zoom-api/methods/#operation/pastMeetings) | `meeting:read:list_past_instances`, `meeting:read:list_past_instances:admin` |
| [List past meeting instances](/docs/api/rest/reference/zoom-api/ma/#operation/pastMeetings) | `meeting:read:list_past_instances:master` |
| [Get past meeting participants](/docs/api/rest/reference/zoom-api/methods/#operation/pastMeetingParticipants) | `meeting:read:list_past_participants`, `meeting:read:list_past_participants:admin` |
| [Get a meeting SIP URI with passcode](/docs/api/rest/reference/zoom-api/methods/#operation/getSipDialingWithPasscode) | `meeting:write:sip_dialing`, `meeting:write:sip_dialing:admin` |
| [Create a meeting](/docs/api/rest/reference/zoom-api/methods/#operation/meetingCreate) | `meeting:write:meeting`, `meeting:write:meeting:admin` |
| [Create a meeting](/docs/api/rest/reference/zoom-api/ma/#operation/meetingCreate) | `meeting:write:meeting:master` |
| [Update meeting status](/docs/api/rest/reference/zoom-api/methods/#operation/meetingStatus) | `meeting:update:status`, `meeting:update:status:admin` |
| [Update meeting status](/docs/api/rest/reference/zoom-api/ma/#operation/meetingStatus) | `meeting:update:status:master` |
| [Get past meeting details](/docs/api/rest/reference/zoom-api/methods/#operation/pastMeetingDetails) | `meeting:read:past_meeting`, `meeting:read:past_meeting:admin` |
| [List meetings](/docs/api/rest/reference/zoom-api/methods/#operation/meetings) | `meeting:read:list_meetings`, `meeting:read:list_meetings:admin` |
| [List meetings](/docs/api/rest/reference/zoom-api/ma/#operation/meetings) | `meeting:read:list_meetings:master` |
| [Update a meeting](/docs/api/rest/reference/zoom-api/methods/#operation/meetingUpdate) | `meeting:update:meeting`, `meeting:update:meeting:admin` |
| [Update a meeting](/docs/api/rest/reference/zoom-api/ma/#operation/meetingUpdate) | `meeting:update:meeting:master` |
| [Delete a meeting](/docs/api/rest/reference/zoom-api/methods/#operation/meetingDelete) | `meeting:delete:meeting`, `meeting:delete:meeting:admin` |
| [Delete a meeting](/docs/api/rest/reference/zoom-api/ma/#operation/meetingDelete) | `meeting:delete:meeting:master` |
| [Update participant Real-Time Media Streams (RTMS) app status](/docs/api/rest/reference/zoom-api/methods/#operation/meetingRTMSStatusUpdate) | `meeting:update:participant_rtms_app_status`, `meeting:update:participant_rtms_app_status:admin` |
| [Get a meeting](/docs/api/rest/reference/zoom-api/methods/#operation/meeting) | `meeting:read:meeting`, `meeting:read:meeting:admin` |
| [Get a meeting](/docs/api/rest/reference/zoom-api/ma/#operation/meeting) | `meeting:read:meeting:master` |
| [List upcoming meetings](/docs/api/rest/reference/zoom-api/methods/#operation/listUpcomingMeeting) | `meeting:read:list_upcoming_meetings`, `meeting:read:list_upcoming_meetings:admin` |
| [List past meetings' Q&A](/docs/api/rest/reference/zoom-api/methods/#operation/listPastMeetingQA) | `meeting:read:past_qa`, `meeting:read:past_qa:admin` |
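
The scopes in the table above share one shape: three colon-separated segments, optionally followed by `admin` or `master`. A minimal parser for that pattern is sketched below. The field names follow the granular scope format `<service>:<action>:<data_claim>:<access>`, where an empty access segment means user-level; `parse_scope` itself is a hypothetical helper.

```python
from typing import NamedTuple


class Scope(NamedTuple):
    # Segments of the format <service>:<action>:<data_claim>:<access>.
    service: str
    action: str
    data_claim: str
    access: str


def parse_scope(value: str) -> Scope:
    """Hypothetical helper: split a granular scope into its segments."""
    parts = value.split(":")
    if len(parts) == 3:
        # A scope with no suffix is user-level.
        return Scope(*parts, "user")
    if len(parts) == 4 and parts[3] in ("admin", "master"):
        return Scope(*parts)
    raise ValueError(f"unrecognized scope format: {value!r}")


print(parse_scope("meeting:write:meeting").access)        # user
print(parse_scope("meeting:update:status:admin").access)  # admin
```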

### Personal Audio Conference (PAC)

| API Endpoint | Granular Scopes |
|--------------|-----------------|
| [List a user's PAC accounts](/docs/api/rest/reference/zoom-api/methods/#operation/userPACs) | `pac:read:list_pac_accounts`, `pac:read:list_pac_accounts:admin` |
| [List a user's PAC accounts](/docs/api/rest/reference/zoom-api/ma/#operation/userPACs) | `pac:read:list_pac_accounts:master` |

### Polls

| API Endpoint | Granular Scopes |
|--------------|-----------------|
| [Delete a meeting poll](/docs/api/rest/reference/zoom-api/methods/#operation/meetingPollDelete) | `meeting:delete:poll`, `meeting:delete:poll:admin` |
| [Delete a meeting poll](/docs/api/rest/reference/zoom-api/ma/#operation/meetingPollDelete) | `meeting:delete:poll:master` |
| [List meeting polls](/docs/api/rest/reference/zoom-api/methods/#operation/meetingPolls) | `meeting:read:list_polls`, `meeting:read:list_polls:admin` |
| [List meeting polls](/docs/api/rest/reference/zoom-api/ma/#operation/meetingPolls) | `meeting:read:list_polls:master` |
| [List a past meeting's poll results](/docs/api/rest/reference/zoom-api/methods/#operation/listPastMeetingPolls) | `meeting:read:list_poll_results`, `meeting:read:list_poll_results:admin` |
| [Perform batch poll creation](/docs/api/rest/reference/zoom-api/methods/#operation/createBatchPolls) | `meeting:write:batch_polls`, `meeting:write:batch_polls:admin` |
| [Perform batch poll creation](/docs/api/rest/reference/zoom-api/ma/#operation/createBatchPolls) | `meeting:write:batch_polls:master` |
| [Create a meeting poll](/docs/api/rest/reference/zoom-api/methods/#operation/meetingPollCreate) | `meeting:write:poll`, `meeting:write:poll:admin` |
| [Create a meeting poll](/docs/api/rest/reference/zoom-api/ma/#operation/meetingPollCreate) | `meeting:write:poll:master` |
| [Get a meeting poll](/docs/api/rest/reference/zoom-api/methods/#operation/meetingPollGet) | `meeting:read:poll`, `meeting:read:poll:admin` |
| [Get a meeting poll](/docs/api/rest/reference/zoom-api/ma/#operation/meetingPollGet) | `meeting:read:poll:master` |
| [Update a meeting poll](/docs/api/rest/reference/zoom-api/methods/#operation/meetingPollUpdate) | `meeting:update:poll`, `meeting:update:poll:admin` |
| [Update a meeting poll](/docs/api/rest/reference/zoom-api/ma/#operation/meetingPollUpdate) | `meeting:update:poll:master` |
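
Not every poll operation is listed at every level: the poll results row has no `master` counterpart above. The sketch below collects the scopes for a multi-step workflow and fails early when a step has no listed scope at the chosen level. The step names, the `user` label for unsuffixed scopes, and `scopes_for` are hypothetical.

```python
ALL_LEVELS = {"user", "admin", "master"}

# Hypothetical step names mapped to (base scope, levels listed in the table).
POLL_SCOPES = {
    "create": ("meeting:write:poll", ALL_LEVELS),
    "list": ("meeting:read:list_polls", ALL_LEVELS),
    "results": ("meeting:read:list_poll_results", {"user", "admin"}),
}


def scopes_for(steps, level):
    """Hypothetical helper: sorted, de-duplicated scopes for a workflow."""
    scopes = set()
    for step in steps:
        base, levels = POLL_SCOPES[step]
        if level not in levels:
            raise ValueError(f"no {level} scope listed for step {step!r}")
        # Assumption: "user" means the scope carries no suffix.
        scopes.add(base if level == "user" else f"{base}:{level}")
    return sorted(scopes)


print(scopes_for(["create", "results"], "admin"))
# ['meeting:read:list_poll_results:admin', 'meeting:write:poll:admin']
```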

### Reports

| API Endpoint | Granular Scopes |
|--------------|-----------------|
| [Get a meeting activities report](/docs/api/rest/reference/zoom-api/methods/#operation/reportMeetingactivitylogs) | `report:read:meeting_activity_log:admin` |
| [Get a meeting activities report](/docs/api/rest/reference/zoom-api/ma/#operation/reportMeetingactivitylogs) | `report:read:meeting_activity_log:master` |
| [Get telephone reports](/docs/api/rest/reference/zoom-api/methods/#operation/reportTelephone) | `report:read:telephone:admin` |
| [Get telephone reports](/docs/api/rest/reference/zoom-api/ma/#operation/reportTelephone) | `report:read:telephone:master` |
| [Get meeting detail reports](/docs/api/rest/reference/zoom-api/methods/#operation/reportMeetingDetails) | `report:read:meeting:admin` |
| [Get meeting detail reports](/docs/api/rest/reference/zoom-api/ma/#operation/reportMeetingDetails) | `report:read:meeting:master` |
| [Get operation logs report](/docs/api/rest/reference/zoom-api/methods/#operation/reportOperationLogs) | `report:read:operation_logs:admin` |
| [Get operation logs report](/docs/api/rest/reference/zoom-api/ma/#operation/reportOperationLogs) | `report:read:operation_logs:master` |
| [Get meeting Q&A report](/docs/api/rest/reference/zoom-api/methods/#operation/reportMeetingQA) | `report:read:meeting_qna:admin` |
| [Get meeting Q&A report](/docs/api/rest/reference/zoom-api/ma/#operation/reportMeetingQA) | `report:read:meeting_qna:master` |
| [Get history meeting and webinar list](/docs/api/rest/reference/zoom-api/methods/#operation/Gethistorymeetingandwebinarlist) | `report:read:list_history_meetings:admin` |
| [Get history meeting and webinar list](/docs/api/rest/reference/zoom-api/ma/#operation/Gethistorymeetingandwebinarlist) | `report:read:list_history_meetings:master` |
| [Get remote support report](/docs/api/rest/reference/zoom-api/methods/#operation/Getremotesupportreport) | `report:read:remote_support:admin` |
| [Get remote support report](/docs/api/rest/reference/zoom-api/ma/#operation/Getremotesupportreport) | `report:read:remote_support:master` |
| [Get webinar poll reports](/docs/api/rest/reference/zoom-api/methods/#operation/reportWebinarPolls) | `report:read:list_webinar_polls:admin` |
| [Get webinar poll reports](/docs/api/rest/reference/zoom-api/ma/#operation/reportWebinarPolls) | `report:read:list_webinar_polls:master` |
| [Get webinar Q&A report](/docs/api/rest/reference/zoom-api/methods/#operation/reportWebinarQA) | `report:read:webinar_qna:admin` |
| [Get webinar Q&A report](/docs/api/rest/reference/zoom-api/ma/#operation/reportWebinarQA) | `report:read:webinar_qna:master` |
| [Get sign-in / sign-out activity report](/docs/api/rest/reference/zoom-api/methods/#operation/reportSignInSignOutActivities) | `report:read:user_activities:admin` |
| [Get sign-in / sign-out activity report](/docs/api/rest/reference/zoom-api/ma/#operation/reportSignInSignOutActivities) | `report:read:user_activities:master` |
| [Get meeting poll reports](/docs/api/rest/reference/zoom-api/methods/#operation/reportMeetingPolls) | `report:read:list_meeting_polls:admin` |
| [Get meeting poll reports](/docs/api/rest/reference/zoom-api/ma/#operation/reportMeetingPolls) | `report:read:list_meeting_polls:master` |
| [Get meeting reports](/docs/api/rest/reference/zoom-api/methods/#operation/reportMeetings) | `report:read:user:admin` |
| [Get meeting reports](/docs/api/rest/reference/zoom-api/ma/#operation/reportMeetings) | `report:read:user:master` |
| [Get active or inactive host reports](/docs/api/rest/reference/zoom-api/methods/#operation/reportUsers) | `report:read:list_users:admin` |
| [Get active or inactive host reports](/docs/api/rest/reference/zoom-api/ma/#operation/reportUsers) | `report:read:list_users:master` |
| [Get webinar participant reports](/docs/api/rest/reference/zoom-api/methods/#operation/reportWebinarParticipants) | `report:read:list_webinar_participants:admin` |
| [Get webinar participant reports](/docs/api/rest/reference/zoom-api/ma/#operation/reportWebinarParticipants) | `report:read:list_webinar_participants:master` |
| [Get upcoming events reports](/docs/api/rest/reference/zoom-api/methods/#operation/reportUpcomingEvents) | `report:read:upcoming_meetings_webinars:admin` |
| [Get upcoming events reports](/docs/api/rest/reference/zoom-api/ma/#operation/reportUpcomingEvents) | `report:read:upcoming_meetings_webinars:master` |
| [Get webinar survey report](/docs/api/rest/reference/zoom-api/methods/#operation/reportWebinarSurvey) | `report:read:webinar_survey:admin` |
| [Get webinar survey report](/docs/api/rest/reference/zoom-api/ma/#operation/reportWebinarSurvey) | `report:read:webinar_survey:master` |
| [Get meeting participant reports](/docs/api/rest/reference/zoom-api/methods/#operation/reportMeetingParticipants) | `report:read:list_meeting_participants:admin` |
| [Get meeting participant reports](/docs/api/rest/reference/zoom-api/ma/#operation/reportMeetingParticipants) | `report:read:list_meeting_participants:master` |
| [Get billing reports](/docs/api/rest/reference/zoom-api/methods/#operation/getBillingReport) | `report:read:billing:admin` |
| [Get billing reports](/docs/api/rest/reference/zoom-api/ma/#operation/getBillingReport) | `report:read:billing:master` |
| [Get webinar detail reports](/docs/api/rest/reference/zoom-api/methods/#operation/reportWebinarDetails) | `report:read:webinar:admin` |
| [Get webinar detail reports](/docs/api/rest/reference/zoom-api/ma/#operation/reportWebinarDetails) | `report:read:webinar:master` |
| [Get billing invoice reports](/docs/api/rest/reference/zoom-api/methods/#operation/getBillingInvoicesReports) | `report:read:billing_invoice:admin` |
| [Get billing invoice reports](/docs/api/rest/reference/zoom-api/ma/#operation/getBillingInvoicesReports) | `report:read:billing_invoice:master` |
| [Get meeting survey report](/docs/api/rest/reference/zoom-api/methods/#operation/reportMeetingSurvey) | `report:read:meeting_survey:admin` |
| [Get meeting survey report](/docs/api/rest/reference/zoom-api/ma/#operation/reportMeetingSurvey) | `report:read:meeting_survey:master` |
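
Every report row above lists only an `admin` or `master` scope, with no unsuffixed variant. A minimal sketch of reading the meeting participant report: it checks for the `admin` scope, then follows page tokens until none is returned. The path, the `page_size` and `next_page_token` parameters, and the `participants` key are assumptions; `fetch_page` is a hypothetical stand-in for an authenticated HTTP call.

```python
REQUIRED_SCOPE = "report:read:list_meeting_participants:admin"


def iter_participants(meeting_id, granted_scope, fetch_page):
    """Hypothetical helper: yield participants across all pages."""
    # Assumption: granted_scope is space-delimited.
    if REQUIRED_SCOPE not in granted_scope.split():
        raise PermissionError(f"missing scope {REQUIRED_SCOPE}")
    path = f"/report/meetings/{meeting_id}/participants"  # assumption: path
    params = {"page_size": 30}  # assumption: parameter name
    while True:
        page = fetch_page(path, params)
        yield from page["participants"]  # assumption: response key
        next_token = page.get("next_page_token")  # assumption: response key
        if not next_token:
            return
        params = {**params, "next_page_token": next_token}


def fake_fetch(path, params):
    """Offline stand-in that serves two pages of placeholder data."""
    if "next_page_token" not in params:
        return {"participants": [{"name": "A"}], "next_page_token": "t1"}
    return {"participants": [{"name": "B"}], "next_page_token": ""}


names = [p["name"] for p in iter_participants(123, REQUIRED_SCOPE, fake_fetch)]
print(names)  # ['A', 'B']
```

Because `iter_participants` is a generator, the scope check runs when iteration starts, not when the function is called.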

### SIP Connected Audio

| API Endpoint | Granular Scopes |
|--------------|-----------------|
| [List internal call-out countries](/docs/api/rest/reference/zoom-api/ma/#operation/ListInternalCall-outCountries) | `sip_connected_audio:read:callout_countries:master`, `sip_connected_audio:read:callout_countries:admin` |
| [List internal numbers](/docs/api/rest/reference/zoom-api/ma/#operation/ListInternalNumbers) | `sip_connected_audio:read:internal_numbers:master`, `sip_connected_audio:read:internal_numbers:admin` |
| [Add internal call-out countries](/docs/api/rest/reference/zoom-api/ma/#operation/AddInternalCall-outCountries) | `sip_connected_audio:write:callout_countries:master`, `sip_connected_audio:write:callout_countries:admin` |
| [Assign SIP trunk configuration](/docs/api/rest/reference/zoom-api/ma/#operation/AssignSIPTrunkConfiguration) | `sip_connected_audio:update:settings:master`, `sip_connected_audio:update:settings:admin` |
| [Add internal numbers](/docs/api/rest/reference/zoom-api/ma/#operation/AddInternalNumbers) | `sip_connected_audio:write:internal_numbers:master`, `sip_connected_audio:write:internal_numbers:admin` |
| [Get SIP trunk configuration](/docs/api/rest/reference/zoom-api/ma/#operation/GetSIPTrunkConfiguration) | `sip_connected_audio:read:settings:master`, `sip_connected_audio:read:settings:admin` |
| [List SIP trunks](/docs/api/rest/reference/zoom-api/ma/#operation/ListSIPTrunks) | `sip_connected_audio:read:trunks:master`, `sip_connected_audio:read:trunks:admin` |
| [Assign SIP trunks](/docs/api/rest/reference/zoom-api/ma/#operation/AssignSIPTrunks) | `sip_connected_audio:write:trunks:master` |
| [Delete a SIP trunk](/docs/api/rest/reference/zoom-api/ma/#operation/DeleteASIPTrunk) | `sip_connected_audio:delete:trunks:master` |
| [Delete all numbers](/docs/api/rest/reference/zoom-api/ma/#operation/DeleteAllNumbers) | `sip_connected_audio:delete:numbers:master` |
| [Assign numbers](/docs/api/rest/reference/zoom-api/ma/#operation/AssignNumbers) | `sip_connected_audio:write:numbers:master` |
| [Delete an internal number](/docs/api/rest/reference/zoom-api/ma/#operation/DeleteAnInternalNumber) | `sip_connected_audio:delete:internal_numbers:master`, `sip_connected_audio:delete:internal_numbers:admin` |
| [List SIP trunk numbers](/docs/api/rest/reference/zoom-api/ma/#operation/listSipTrunkNumbers) | `sip_connected_audio:read:numbers:master` |
| [Update an internal number](/docs/api/rest/reference/zoom-api/ma/#operation/UpdateAnInternalNumber) | `sip_connected_audio:update:internal_numbers:master`, `sip_connected_audio:update:internal_numbers:admin` |
| [Delete internal call-out country](/docs/api/rest/reference/zoom-api/ma/#operation/DeleteInternalCall-outCountry) | `sip_connected_audio:delete:callout_countries:master`, `sip_connected_audio:delete:callout_countries:admin` |
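
Some SIP Connected Audio rows list both `master` and `admin` scopes, while others list only `master`. One way to separate them is to parse the rows directly, as sketched here on three rows copied from the table. The regular expression assumes the exact row layout used in this file, and the helper names are hypothetical.

```python
import re

# Assumption: rows look like "| [name](link) | scopes |".
ROW = re.compile(r"^\| \[(?P<name>[^\]]+)\]\((?P<link>[^)]+)\) \| (?P<scopes>.+) \|$")

ROWS = [
    "| [List SIP trunks](/docs/api/rest/reference/zoom-api/ma/#operation/ListSIPTrunks) | `sip_connected_audio:read:trunks:master`, `sip_connected_audio:read:trunks:admin` |",
    "| [Assign SIP trunks](/docs/api/rest/reference/zoom-api/ma/#operation/AssignSIPTrunks) | `sip_connected_audio:write:trunks:master` |",
    "| [Delete a SIP trunk](/docs/api/rest/reference/zoom-api/ma/#operation/DeleteASIPTrunk) | `sip_connected_audio:delete:trunks:master` |",
]


def parse_row(row):
    """Hypothetical helper: return (name, scopes), or None for other lines."""
    match = ROW.match(row)
    if match is None:
        return None  # header, separator, or non-table line
    # Each scope is wrapped in backticks.
    return match["name"], re.findall(r"`([^`]+)`", match["scopes"])


def master_only(rows):
    """Hypothetical helper: names of rows whose scopes all end in :master."""
    parsed = filter(None, map(parse_row, rows))
    return [name for name, scopes in parsed if all(s.endswith(":master") for s in scopes)]


print(master_only(ROWS))  # ['Assign SIP trunks', 'Delete a SIP trunk']
```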

### SIP Phone

| API Endpoint | Granular Scopes |
|--------------|-----------------|
| [Enable SIP phone](/docs/api/rest/reference/zoom-api/methods/#operation/EnableSIPPhonePhones) | `sip_phone:write:sip_phone:admin` |
| [Enable SIP phone](/docs/api/rest/reference/zoom-api/ma/#operation/EnableSIPPhonePhones) | `sip_phone:write:sip_phone:master` |
| [Update SIP phone](/docs/api/rest/reference/zoom-api/methods/#operation/UpdateSIPPhonePhones) | `sip_phone:update:sip_phone:admin` |
| [Update SIP phone](/docs/api/rest/reference/zoom-api/ma/#operation/UpdateSIPPhonePhones) | `sip_phone:update:sip_phone:master` |
| [List SIP phones](/docs/api/rest/reference/zoom-api/methods/#operation/ListSIPPhonePhones) | `sip_phone:read:list_sip_phones:admin` |
| [List SIP phones](/docs/api/rest/reference/zoom-api/ma/#operation/ListSIPPhonePhones) | `sip_phone:read:list_sip_phones:master` |
| [Delete SIP phone](/docs/api/rest/reference/zoom-api/methods/#operation/deleteSIPPhonePhones) | `sip_phone:delete:sip_phone:admin` |
| [Delete SIP phone](/docs/api/rest/reference/zoom-api/ma/#operation/deleteSIPPhonePhones) | `sip_phone:delete:sip_phone:master` |

### Summaries

| API Endpoint | Granular Scopes |
|--------------|-----------------|
| [List an account's meeting or webinar summaries](/docs/api/rest/reference/zoom-api/methods/#operation/Listmeetingsummaries) | `meeting:read:list_summaries:admin` |
| [List an account's meeting or webinar summaries](/docs/api/rest/reference/zoom-api/ma/#operation/Listmeetingsummaries) | `meeting:read:list_summaries:master` |
| [Delete a meeting or webinar summary](/docs/api/rest/reference/zoom-api/methods/#operation/Deletemeetingorwebinarsummary) | `meeting:delete:summary`, `meeting:delete:summary:admin` |
| [Delete a meeting or webinar summary](/docs/api/rest/reference/zoom-api/ma/#operation/Deletemeetingorwebinarsummary) | `meeting:delete:summary:master` |
| [Get a meeting or webinar summary](/docs/api/rest/reference/zoom-api/methods/#operation/Getameetingsummary) | `meeting:read:summary`, `meeting:read:summary:admin` |
| [Get a meeting or webinar summary](/docs/api/rest/reference/zoom-api/ma/#operation/Getameetingsummary) | `meeting:read:summary:master` |
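
A minimal sketch of building the URL for the "Get a meeting or webinar summary" row, which lists `meeting:read:summary` at user level. It assumes the base URL and path shown, that the identifier is a meeting UUID, and that a UUID starting with `/` or containing `//` must be percent-encoded twice; confirm each against the linked reference. The helper names are hypothetical.

```python
from urllib.parse import quote

API_BASE = "https://api.zoom.us/v2"  # assumption: REST API base URL


def encode_uuid(uuid: str) -> str:
    """Hypothetical helper: percent-encode a UUID for use as a path segment."""
    once = quote(uuid, safe="")  # safe="" makes quote() encode "/" as well
    # Assumption: these two cases require a second round of encoding.
    if uuid.startswith("/") or "//" in uuid:
        return quote(once, safe="")
    return once


def summary_url(uuid: str) -> str:
    """Hypothetical helper: URL for fetching one summary."""
    return f"{API_BASE}/meetings/{encode_uuid(uuid)}/meeting_summary"  # assumption: path


# Placeholder identifiers, not real UUIDs.
print(encode_uuid("abc+def=="))  # abc%2Bdef%3D%3D
print(encode_uuid("/abc=="))     # %252Fabc%253D%253D
```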

### Surveys

| API Endpoint | Granular Scopes |
|--------------|-----------------|
| [Update a meeting survey](/docs/api/rest/reference/zoom-api/methods/#operation/meetingSurveyUpdate) | `meeting:update:survey`, `meeting:update:survey:admin` |
| [Update a meeting survey](/docs/api/rest/reference/zoom-api/ma/#operation/meetingSurveyUpdate) | `meeting:update:survey:master` |
| [Get a meeting survey](/docs/api/rest/reference/zoom-api/methods/#operation/meetingSurveyGet) | `meeting:read:survey`, `meeting:read:survey:admin` |
| [Get a meeting survey](/docs/api/rest/reference/zoom-api/ma/#operation/meetingSurveyGet) | `meeting:read:survey:master` |
| [Delete a meeting survey](/docs/api/rest/reference/zoom-api/methods/#operation/meetingSurveyDelete) | `meeting:delete:survey`, `meeting:delete:survey:admin` |
| [Delete a meeting survey](/docs/api/rest/reference/zoom-api/ma/#operation/meetingSurveyDelete) | `meeting:delete:survey:master` |

### Telephony Service Provider (TSP)

| API Endpoint | Granular Scopes |
|--------------|-----------------|
| [Add a user's TSP account](/docs/api/rest/reference/zoom-api/methods/#operation/userTSPCreate) | `tsp:write:tsp_account`, `tsp:write:tsp_account:admin` |
| [Add a user's TSP account](/docs/api/rest/reference/zoom-api/ma/#operation/userTSPCreate) | `tsp:write:tsp_account:master` |
| [Get an account's TSP information](/docs/api/rest/reference/zoom-api/methods/#operation/tsp) | `tsp:read:tsp:admin` |
| [Get an account's TSP information](/docs/api/rest/reference/zoom-api/ma/#operation/tsp) | `tsp:read:tsp:master` |
| [Update a TSP account](/docs/api/rest/reference/zoom-api/methods/#operation/userTSPUpdate) | `tsp:update:tsp_account`, `tsp:update:tsp_account:admin` |
| [Update a TSP account](/docs/api/rest/reference/zoom-api/ma/#operation/userTSPUpdate) | `tsp:update:tsp_account:master` |
| [Delete a user's TSP account](/docs/api/rest/reference/zoom-api/methods/#operation/userTSPDelete) | `tsp:delete:tsp_account`, `tsp:delete:tsp_account:admin` |
| [Delete a user's TSP account](/docs/api/rest/reference/zoom-api/ma/#operation/userTSPDelete) | `tsp:delete:tsp_account:master` |
| [Set global dial-in URL for a TSP user](/docs/api/rest/reference/zoom-api/methods/#operation/tspUrlUpdate) | `tsp:update:tsp_settings`, `tsp:update:tsp_settings:admin` |
| [Set global dial-in URL for a TSP user](/docs/api/rest/reference/zoom-api/ma/#operation/tspUrlUpdate) | `tsp:update:tsp_settings:master` |
| [Get a user's TSP account](/docs/api/rest/reference/zoom-api/methods/#operation/userTSP) | `tsp:read:tsp_account`, `tsp:read:tsp_account:admin` |
| [Get a user's TSP account](/docs/api/rest/reference/zoom-api/ma/#operation/userTSP) | `tsp:read:tsp_account:master` |
| [Update an account's TSP information](/docs/api/rest/reference/zoom-api/methods/#operation/tspUpdate) | `tsp:update:tsp:admin` |
| [Update an account's TSP information](/docs/api/rest/reference/zoom-api/ma/#operation/tspUpdate) | `tsp:update:tsp:master` |
| [List a user's TSP accounts](/docs/api/rest/reference/zoom-api/methods/#operation/userTSPs) | `tsp:read:list_tsp_accounts`, `tsp:read:list_tsp_accounts:admin` |
| [List a user's TSP accounts](/docs/api/rest/reference/zoom-api/ma/#operation/userTSPs) | `tsp:read:list_tsp_accounts:master` |
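
Each TSP operation appears twice above, once under `methods/` and once under `ma/` with the `master` scope. The sketch below shows how scope and request path might vary together for the `userTSPs` operation. The paths, the `me` alias, and the `/accounts/{accountId}` prefix for master calls are assumptions; `list_tsp_call` and the `user` label are hypothetical.

```python
BASE_SCOPE = "tsp:read:list_tsp_accounts"


def list_tsp_call(level, user_id="me", account_id=None):
    """Hypothetical helper: return (scope, path) for listing TSP accounts."""
    if level == "user":
        # Assumption: "me" refers to the user who authorized the app.
        return BASE_SCOPE, "/users/me/tsp"
    if level == "admin":
        return f"{BASE_SCOPE}:admin", f"/users/{user_id}/tsp"  # assumption: path
    if level == "master":
        if account_id is None:
            raise ValueError("master calls need an account_id")
        # Assumption: master calls prefix the path with the target account.
        return f"{BASE_SCOPE}:master", f"/accounts/{account_id}/users/{user_id}/tsp"
    raise ValueError(f"unknown level: {level!r}")


# Placeholder identifiers only.
print(list_tsp_call("master", user_id="USER", account_id="ACCT"))
# ('tsp:read:list_tsp_accounts:master', '/accounts/ACCT/users/USER/tsp')
```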

### Templates

| API Endpoint | Granular Scopes |
|--------------|-----------------|
| [List meeting templates](/docs/api/rest/reference/zoom-api/methods/#operation/listMeetingTemplates) | `meeting:read:list_templates`, `meeting:read:list_templates:admin` |
| [List meeting templates](/docs/api/rest/reference/zoom-api/ma/#operation/listMeetingTemplates) | `meeting:read:list_templates:master` |
| [Create a meeting template from an existing meeting](/docs/api/rest/reference/zoom-api/methods/#operation/meetingTemplateCreate) | `meeting:write:template`, `meeting:write:template:admin` |
| [Create a meeting template from an existing meeting](/docs/api/rest/reference/zoom-api/ma/#operation/meetingTemplateCreate) | `meeting:write:template:master` |

### Tracking Field

| API Endpoint | Granular Scopes |
|--------------|-----------------|
| [Get a tracking field](/docs/api/rest/reference/zoom-api/methods/#operation/trackingfieldGet) | `tracking_field:read:tracking_field:admin` |
| [Get a tracking field](/docs/api/rest/reference/zoom-api/ma/#operation/trackingfieldGet) | `tracking_field:read:tracking_field:master` |
| [Delete a tracking field](/docs/api/rest/reference/zoom-api/methods/#operation/trackingfieldDelete) | `tracking_field:delete:tracking_field:admin` |
| [Delete a tracking field](/docs/api/rest/reference/zoom-api/ma/#operation/trackingfieldDelete) | `tracking_field:delete:tracking_field:master` |
| [List tracking fields](/docs/api/rest/reference/zoom-api/methods/#operation/trackingfieldList) | `tracking_field:read:list_tracking_fields:admin` |
| [List tracking fields](/docs/api/rest/reference/zoom-api/ma/#operation/trackingfieldList) | `tracking_field:read:list_tracking_fields:master` |
| [Create a tracking field](/docs/api/rest/reference/zoom-api/methods/#operation/trackingfieldCreate) | `tracking_field:write:tracking_field:admin` |
| [Create a tracking field](/docs/api/rest/reference/zoom-api/ma/#operation/trackingfieldCreate) | `tracking_field:write:tracking_field:master` |
| [Update a tracking field](/docs/api/rest/reference/zoom-api/methods/#operation/trackingfieldUpdate) | `tracking_field:update:tracking_field:admin` |
| [Update a tracking field](/docs/api/rest/reference/zoom-api/ma/#operation/trackingfieldUpdate) | `tracking_field:update:tracking_field:master` |
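
The tracking field rows follow a regular pattern: create maps to `write`, get and list map to `read`, and list uses a separate plural resource. A minimal sketch that derives the scope from the operation is shown below. The operation labels and `tracking_scope` are hypothetical, and the pattern is taken from this table only; it should not be assumed to hold elsewhere ("Get a meeting SIP URI with passcode", for example, lists a `write` scope).

```python
# Hypothetical operation labels mapped to (action, resource) from the table.
SEGMENTS = {
    "get": ("read", "tracking_field"),
    "list": ("read", "list_tracking_fields"),
    "create": ("write", "tracking_field"),
    "update": ("update", "tracking_field"),
    "delete": ("delete", "tracking_field"),
}


def tracking_scope(operation: str, level: str = "admin") -> str:
    """Hypothetical helper: build the scope string for one operation."""
    # The table lists only admin and master variants.
    if level not in ("admin", "master"):
        raise ValueError(f"no {level!r} scope listed for tracking fields")
    action, resource = SEGMENTS[operation]
    return f"tracking_field:{action}:{resource}:{level}"


print(tracking_scope("list"))              # tracking_field:read:list_tracking_fields:admin
print(tracking_scope("create", "master"))  # tracking_field:write:tracking_field:master
```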

### Webinars

| API Endpoint | Granular Scopes |
|--------------|-----------------|
| [Delete a webinar](/docs/api/rest/reference/zoom-api/methods/#operation/webinarDelete) | `webinar:delete:webinar`, `webinar:delete:webinar:admin` |
| [Delete a webinar](/docs/api/rest/reference/zoom-api/ma/#operation/webinarDelete) | `webinar:delete:webinar:master` |
| [List registration questions](/docs/api/rest/reference/zoom-api/methods/#operation/webinarRegistrantsQuestionsGet) | `webinar:read:list_registration_questions`, `webinar:read:list_registration_questions:admin` |
| [List registration questions](/docs/api/rest/reference/zoom-api/ma/#operation/webinarRegistrantsQuestionsGet) | `webinar:read:list_registration_questions:master` |
| [Get a webinar's join token for local recording](/docs/api/rest/reference/zoom-api/methods/#operation/webinarLocalRecordingJoinToken) | `webinar:read:local_recording_token`, `webinar:read:local_recording_token:admin` |
| [Create a webinar's poll](/docs/api/rest/reference/zoom-api/methods/#operation/webinarPollCreate) | `webinar:write:poll`, `webinar:write:poll:admin` |
| [Create a webinar's poll](/docs/api/rest/reference/zoom-api/ma/#operation/webinarPollCreate) | `webinar:write:poll:master` |
| [Upload a webinar's branding virtual background](/docs/api/rest/reference/zoom-api/methods/#operation/uploadWebinarBrandingVB) | `webinar:write:branding_virtual_background`, `webinar:write:branding_virtual_background:admin` |
| [Upload a webinar's branding virtual background](/docs/api/rest/reference/zoom-api/ma/#operation/uploadWebinarBrandingVB) | `webinar:write:branding_virtual_background:master` |
| [List a webinar's polls](/docs/api/rest/reference/zoom-api/methods/#operation/webinarPolls) | `webinar:read:list_polls`, `webinar:read:list_polls:admin` |
| [List a webinar's polls](/docs/api/rest/reference/zoom-api/ma/#operation/webinarPolls) | `webinar:read:list_polls:master` |
| [Update a registrant's status](/docs/api/rest/reference/zoom-api/methods/#operation/webinarRegistrantStatus) | `webinar:update:registrant_status`, `webinar:update:registrant_status:admin` |
| [Update a registrant's status](/docs/api/rest/reference/zoom-api/ma/#operation/webinarRegistrantStatus) | `webinar:update:registrant_status:master` |
| [Update a livestream](/docs/api/rest/reference/zoom-api/methods/#operation/webinarLiveStreamUpdate) | `webinar:update:livestream`, `webinar:update:livestream:admin` |
| [Update a livestream](/docs/api/rest/reference/zoom-api/ma/#operation/webinarLiveStreamUpdate) | `webinar:update:livestream:master` |
| [Remove all panelists](/docs/api/rest/reference/zoom-api/methods/#operation/webinarPanelistsDelete) | `webinar:delete:panelist`, `webinar:delete:panelist:admin` |
| [Remove all panelists](/docs/api/rest/reference/zoom-api/ma/#operation/webinarPanelistsDelete) | `webinar:delete:panelist:master` |
| [Update registration questions](/docs/api/rest/reference/zoom-api/methods/#operation/webinarRegistrantQuestionUpdate) | `webinar:update:registration_question`, `webinar:update:registration_question:admin` |
| [Update registration questions](/docs/api/rest/reference/zoom-api/ma/#operation/webinarRegistrantQuestionUpdate) | `webinar:update:registration_question:master` |
| [Delete a webinar survey](/docs/api/rest/reference/zoom-api/methods/#operation/webinarSurveyDelete) | `webinar:delete:survey`, `webinar:delete:survey:admin` |
| [Delete a webinar survey](/docs/api/rest/reference/zoom-api/ma/#operation/webinarSurveyDelete) | `webinar:delete:survey:master` |
| [Create a webinar template](/docs/api/rest/reference/zoom-api/methods/#operation/webinarTemplateCreate) | `webinar:write:template`, `webinar:write:template:admin` |
| [Create a webinar template](/docs/api/rest/reference/zoom-api/ma/#operation/webinarTemplateCreate) | `webinar:write:template:master` |
| [List webinar templates](/docs/api/rest/reference/zoom-api/methods/#operation/listWebinarTemplates) | `webinar:read:list_templates`, `webinar:read:list_templates:admin` |
| [List webinar templates](/docs/api/rest/reference/zoom-api/ma/#operation/listWebinarTemplates) | `webinar:read:list_templates:master` |
| [Get a webinar](/docs/api/rest/reference/zoom-api/methods/#operation/webinar) | `webinar:read:webinar`, `webinar:read:webinar:admin` |
| [Get a webinar](/docs/api/rest/reference/zoom-api/ma/#operation/webinar) | `webinar:read:webinar:master` |
| [Get livestream details](/docs/api/rest/reference/zoom-api/methods/#operation/getWebinarLiveStreamDetails) | `webinar:read:livestream`, `webinar:read:livestream:admin` |
| [Get livestream details](/docs/api/rest/reference/zoom-api/ma/#operation/getWebinarLiveStreamDetails) | `webinar:read:livestream:master` |
| [Upload a webinar's branding wallpaper](/docs/api/rest/reference/zoom-api/methods/#operation/uploadWebinarBrandingWallpaper) | `webinar:write:branding_wallpaper`, `webinar:write:branding_wallpaper:admin` |
| [Upload a webinar's branding wallpaper](/docs/api/rest/reference/zoom-api/ma/#operation/uploadWebinarBrandingWallpaper) | `webinar:write:branding_wallpaper:master` |
| [Get a webinar poll](/docs/api/rest/reference/zoom-api/methods/#operation/webinarPollGet) | `webinar:read:poll`, `webinar:read:poll:admin` |
| [Get a webinar poll](/docs/api/rest/reference/zoom-api/ma/#operation/webinarPollGet) | `webinar:read:poll:master` |
| [Get a webinar survey](/docs/api/rest/reference/zoom-api/methods/#operation/webinarSurveyGet) | `webinar:read:survey`, `webinar:read:survey:admin` |
| [Get a webinar survey](/docs/api/rest/reference/zoom-api/ma/#operation/webinarSurveyGet) | `webinar:read:survey:master` |
| [Update a webinar poll](/docs/api/rest/reference/zoom-api/methods/#operation/webinarPollUpdate) | `webinar:update:poll`, `webinar:update:poll:admin` |
| [Update a webinar poll](/docs/api/rest/reference/zoom-api/ma/#operation/webinarPollUpdate) | `webinar:update:poll:master` |
| [List past webinar poll results](/docs/api/rest/reference/zoom-api/methods/#operation/listPastWebinarPollResults) | `webinar:read:list_past_polls`, `webinar:read:list_past_polls:admin` |
| [Get a webinar's archive token for local archiving](/docs/api/rest/reference/zoom-api/methods/#operation/webinarLocalArchivingArchiveToken) | `webinar:read:local_archiving_token:admin` |
| [Create a webinar](/docs/api/rest/reference/zoom-api/methods/#operation/webinarCreate) | `webinar:write:webinar`, `webinar:write:webinar:admin` |
| [Create a webinar](/docs/api/rest/reference/zoom-api/ma/#operation/webinarCreate) | `webinar:write:webinar:master` |
| [List webinars](/docs/api/rest/reference/zoom-api/methods/#operation/webinars) | `webinar:read:list_webinars`, `webinar:read:list_webinars:admin` |
| [List webinars](/docs/api/rest/reference/zoom-api/ma/#operation/webinars) | `webinar:read:list_webinars:master` |
| [Set a webinar's default branding virtual background](/docs/api/rest/reference/zoom-api/methods/#operation/setWebinarBrandingVB) | `webinar:update:branding_virtual_background`, `webinar:update:branding_virtual_background:admin` |
| [Set a webinar's default branding virtual background](/docs/api/rest/reference/zoom-api/ma/#operation/setWebinarBrandingVB) | `webinar:update:branding_virtual_background:master` |
| [Get a webinar's session branding](/docs/api/rest/reference/zoom-api/methods/#operation/getWebinarBranding) | `webinar:read:branding`, `webinar:read:branding:admin` |
| [Get a webinar's session branding](/docs/api/rest/reference/zoom-api/ma/#operation/getWebinarBranding) | `webinar:read:branding:master` |
| [Get a webinar's join token for live streaming](/docs/api/rest/reference/zoom-api/methods/#operation/webinarLiveStreamingJoinToken) | `webinar:read:live_streaming_token`, `webinar:read:live_streaming_token:admin` |
| [Delete a webinar's branding wallpaper](/docs/api/rest/reference/zoom-api/methods/#operation/deleteWebinarBrandingWallpaper) | `webinar:delete:branding_wallpaper`, `webinar:delete:branding_wallpaper:admin` |
| [Delete a webinar's branding wallpaper](/docs/api/rest/reference/zoom-api/ma/#operation/deleteWebinarBrandingWallpaper) | `webinar:delete:branding_wallpaper:master` |
| [Get a webinar SIP URI with passcode](/docs/api/rest/reference/zoom-api/methods/#operation/getWebinarSipDialingWithPasscode) | `webinar:write:sip_dialing`, `webinar:write:sip_dialing:admin` |
| [Perform batch registration](/docs/api/rest/reference/zoom-api/methods/#operation/addBatchWebinarRegistrants) | `webinar:write:batch_registrants`, `webinar:write:batch_registrants:admin` |
| [Perform batch registration](/docs/api/rest/reference/zoom-api/ma/#operation/addBatchWebinarRegistrants) | `webinar:write:batch_registrants:master` |
| [Update a webinar](/docs/api/rest/reference/zoom-api/methods/#operation/webinarUpdate) | `webinar:update:webinar`, `webinar:update:webinar:admin` |
| [Update a webinar](/docs/api/rest/reference/zoom-api/ma/#operation/webinarUpdate) | `webinar:update:webinar:master` |
| [Update webinar status](/docs/api/rest/reference/zoom-api/methods/#operation/webinarStatus) | `webinar:update:status`, `webinar:update:status:admin` |
| [Update webinar status](/docs/api/rest/reference/zoom-api/ma/#operation/webinarStatus) | `webinar:update:status:master` |
| [Delete a webinar's branding virtual backgrounds](/docs/api/rest/reference/zoom-api/methods/#operation/deleteWebinarBrandingVB) | `webinar:delete:branding_virtual_background`, `webinar:delete:branding_virtual_background:admin` |
| [Delete a webinar's branding virtual backgrounds](/docs/api/rest/reference/zoom-api/ma/#operation/deleteWebinarBrandingVB) | `webinar:delete:branding_virtual_background:master` |
| [List panelists](/docs/api/rest/reference/zoom-api/methods/#operation/webinarPanelists) | `webinar:read:list_panelists`, `webinar:read:list_panelists:admin` |
| [List panelists](/docs/api/rest/reference/zoom-api/ma/#operation/webinarPanelists) | `webinar:read:list_panelists:master` |
| [Get webinar absentees](/docs/api/rest/reference/zoom-api/methods/#operation/webinarAbsentees) | `webinar:read:list_absentees`, `webinar:read:list_absentees:admin` |
| [Get webinar absentees](/docs/api/rest/reference/zoom-api/ma/#operation/webinarAbsentees) | `webinar:read:list_absentees:master` |
| [Add a webinar registrant](/docs/api/rest/reference/zoom-api/methods/#operation/webinarRegistrantCreate) | `webinar:write:registrant`, `webinar:write:registrant:admin` |
| [Add a webinar registrant](/docs/api/rest/reference/zoom-api/ma/#operation/webinarRegistrantCreate) | `webinar:write:registrant:master` |
| [Get webinar tracking sources](/docs/api/rest/reference/zoom-api/methods/#operation/getTrackingSources) | `webinar:read:list_tracking_sources`, `webinar:read:list_tracking_sources:admin` |
| [Get webinar tracking sources](/docs/api/rest/reference/zoom-api/ma/#operation/getTrackingSources) | `webinar:read:list_tracking_sources:master` |
| [Delete a webinar poll](/docs/api/rest/reference/zoom-api/methods/#operation/webinarPollDelete) | `webinar:delete:poll`, `webinar:delete:poll:admin` |
| [Delete a webinar poll](/docs/api/rest/reference/zoom-api/ma/#operation/webinarPollDelete) | `webinar:delete:poll:master` |
| [Get a webinar's token](/docs/api/rest/reference/zoom-api/methods/#operation/webinarToken) | `webinar:read:token`, `webinar:read:token:admin` |
| [Get a webinar's token](/docs/api/rest/reference/zoom-api/ma/#operation/webinarToken) | `webinar:read:token:master` |
| [Get a webinar registrant](/docs/api/rest/reference/zoom-api/methods/#operation/webinarRegistrantGet) | `webinar:read:registrant`, `webinar:read:registrant:admin` |
| [Get a webinar registrant](/docs/api/rest/reference/zoom-api/ma/#operation/webinarRegistrantGet) | `webinar:read:registrant:master` |
| [Remove a panelist](/docs/api/rest/reference/zoom-api/methods/#operation/webinarPanelistDelete) | `webinar:delete:panelist`, `webinar:delete:panelist:admin` |
| [Remove a panelist](/docs/api/rest/reference/zoom-api/ma/#operation/webinarPanelistDelete) | `webinar:delete:panelist:master` |
| [Delete a webinar's branding name tag](/docs/api/rest/reference/zoom-api/methods/#operation/deleteWebinarBrandingNameTag) | `webinar:delete:branding_name_tag`, `webinar:delete:branding_name_tag:admin` |
| [Delete a webinar's branding name tag](/docs/api/rest/reference/zoom-api/ma/#operation/deleteWebinarBrandingNameTag) | `webinar:delete:branding_name_tag:master` |
| [Update a webinar's branding name tag](/docs/api/rest/reference/zoom-api/methods/#operation/updateWebinarBrandingNameTag) | `webinar:update:branding_name_tag`, `webinar:update:branding_name_tag:admin` |
| [Update a webinar's branding name tag](/docs/api/rest/reference/zoom-api/ma/#operation/updateWebinarBrandingNameTag) | `webinar:update:branding_name_tag:master` |
| [List Q&As of a past webinar](/docs/api/rest/reference/zoom-api/methods/#operation/listPastWebinarQA) | `webinar:read:past_qa`, `webinar:read:past_qa:admin` |
| [Add panelists](/docs/api/rest/reference/zoom-api/methods/#operation/webinarPanelistCreate) | `webinar:write:panelist`, `webinar:write:panelist:admin` |
| [Add panelists](/docs/api/rest/reference/zoom-api/ma/#operation/webinarPanelistCreate) | `webinar:write:panelist:master` |
| [List past webinar instances](/docs/api/rest/reference/zoom-api/methods/#operation/pastWebinars) | `webinar:read:list_past_instances`, `webinar:read:list_past_instances:admin` |
| [List past webinar instances](/docs/api/rest/reference/zoom-api/ma/#operation/pastWebinars) | `webinar:read:list_past_instances:master` |
| [Create a webinar's invite links](/docs/api/rest/reference/zoom-api/methods/#operation/webinarInviteLinksCreate) | `webinar:write:invite_links`, `webinar:write:invite_links:admin` |
| [Create a webinar's invite links](/docs/api/rest/reference/zoom-api/ma/#operation/webinarInviteLinksCreate) | `webinar:write:invite_links:master` |
| [Update live stream status](/docs/api/rest/reference/zoom-api/methods/#operation/webinarLiveStreamStatusUpdate) | `webinar:update:livestream_status`, `webinar:update:livestream_status:admin` |
| [Update live stream status](/docs/api/rest/reference/zoom-api/ma/#operation/webinarLiveStreamStatusUpdate) | `webinar:update:livestream_status:master` |
| [Update a webinar survey](/docs/api/rest/reference/zoom-api/methods/#operation/webinarSurveyUpdate) | `webinar:update:survey`, `webinar:update:survey:admin` |
| [Update a webinar survey](/docs/api/rest/reference/zoom-api/ma/#operation/webinarSurveyUpdate) | `webinar:update:survey:master` |
| [Delete a webinar registrant](/docs/api/rest/reference/zoom-api/methods/#operation/deleteWebinarRegistrant) | `webinar:delete:registrant`, `webinar:delete:registrant:admin` |
| [Delete a webinar registrant](/docs/api/rest/reference/zoom-api/ma/#operation/deleteWebinarRegistrant) | `webinar:delete:registrant:master` |
| [List webinar participants](/docs/api/rest/reference/zoom-api/methods/#operation/listWebinarParticipants) | `webinar:read:list_past_participants`, `webinar:read:list_past_participants:admin` |
| [Create a webinar's branding name tag](/docs/api/rest/reference/zoom-api/methods/#operation/createWebinarBrandingNameTag) | `webinar:write:branding_name_tag`, `webinar:write:branding_name_tag:admin` |
| [Create a webinar's branding name tag](/docs/api/rest/reference/zoom-api/ma/#operation/createWebinarBrandingNameTag) | `webinar:write:branding_name_tag:master` |
| [List webinar registrants](/docs/api/rest/reference/zoom-api/methods/#operation/webinarRegistrants) | `webinar:read:list_registrants`, `webinar:read:list_registrants:admin` |
| [List webinar registrants](/docs/api/rest/reference/zoom-api/ma/#operation/webinarRegistrants) | `webinar:read:list_registrants:master` |
| [Delete a live webinar message](/docs/api/rest/reference/zoom-api/methods/#operation/deleteWebinarChatMessageById) | `webinar:delete:live_webinar_chat_message`, `webinar:delete:live_webinar_chat_message:admin` |
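
One way to use these rows is to check a token's granted scopes before calling an endpoint. The minimal sketch below assumes that the scopes listed in a single row are alternatives (any one is enough) and that the granted scopes arrive as a space-delimited string, as OAuth 2.0 defines. `WEBINAR_SCOPES` and `can_call` are hypothetical names; the keys are the operation IDs from the row links.

```python
# Hypothetical lookup built from three rows of the webinar table.
WEBINAR_SCOPES = {
    "webinarCreate": {"webinar:write:webinar", "webinar:write:webinar:admin"},
    "webinarPanelistCreate": {"webinar:write:panelist", "webinar:write:panelist:admin"},
    "webinarLocalArchivingArchiveToken": {"webinar:read:local_archiving_token:admin"},
}


def can_call(operation: str, granted: str) -> bool:
    """Return True if the token holds at least one scope listed for the operation."""
    # Assumption: scopes in one row are alternatives, and `granted` is space-delimited.
    return not WEBINAR_SCOPES[operation].isdisjoint(granted.split())


granted = "webinar:write:webinar webinar:read:list_webinars"
print(can_call("webinarCreate", granted))          # True
print(can_call("webinarPanelistCreate", granted))  # False
```

The check compares whole strings rather than prefixes, so an unsuffixed scope never passes for a row that lists only an `:admin` scope.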

## Zoom Phone


### Accounts

| API Endpoint | Granular Scopes |
|--------------|-----------------|
| [Delete phone numbers for an account's customized outbound caller ID](/docs/api/rest/reference/phone/methods/#operation/deleteOutboundCallerNumbers) | `phone:delete:customized_number:admin` |
| [Delete phone numbers for an account's customized outbound caller ID](/docs/api/rest/reference/phone/ma/#operation/deleteOutboundCallerNumbers) | `phone:delete:customized_number:master` |
| [Add phone numbers for an account's customized outbound caller ID](/docs/api/rest/reference/phone/methods/#operation/addOutboundCallerNumbers) | `phone:write:customized_number:admin` |
| [Add phone numbers for an account's customized outbound caller ID](/docs/api/rest/reference/phone/ma/#operation/addOutboundCallerNumbers) | `phone:write:customized_number:master` |
| [List an account's customized outbound caller ID phone numbers](/docs/api/rest/reference/phone/methods/#operation/listCustomizeOutboundCallerNumbers) | `phone:read:list_customized_number:admin` |
| [List an account's customized outbound caller ID phone numbers](/docs/api/rest/reference/phone/ma/#operation/listCustomizeOutboundCallerNumbers) | `phone:read:list_customized_number:master` |
| [List an account's Zoom Phone settings](/docs/api/rest/reference/phone/methods/#operation/listZoomPhoneAccountSettings) | `phone:read:list_account_settings:admin` |
| [List an account's Zoom Phone settings](/docs/api/rest/reference/phone/ma/#operation/listZoomPhoneAccountSettings) | `phone:read:list_account_settings:master` |

### Alerts

| API Endpoint | Granular Scopes |
|--------------|-----------------|
| [Delete an alert setting](/docs/api/rest/reference/phone/methods/#operation/DeleteAnAlertSetting) | `phone:delete:alert_setting:admin` |
| [Delete an alert setting](/docs/api/rest/reference/phone/ma/#operation/DeleteAnAlertSetting) | `phone:delete:alert_setting:master` |
| [Get alert setting details](/docs/api/rest/reference/phone/methods/#operation/GetAlertSettingDetails) | `phone:read:alert_setting:admin` |
| [Get alert setting details](/docs/api/rest/reference/phone/ma/#operation/GetAlertSettingDetails) | `phone:read:alert_setting:master` |
| [List alert settings with paging query](/docs/api/rest/reference/phone/methods/#operation/ListAlertSettingsWithPagingQuery) | `phone:read:list_alert_settings:admin` |
| [List alert settings with paging query](/docs/api/rest/reference/phone/ma/#operation/ListAlertSettingsWithPagingQuery) | `phone:read:list_alert_settings:master` |
| [Add an alert setting](/docs/api/rest/reference/phone/methods/#operation/AddAnAlertSetting) | `phone:write:alert_setting:admin` |
| [Add an alert setting](/docs/api/rest/reference/phone/ma/#operation/AddAnAlertSetting) | `phone:write:alert_setting:master` |
| [Update an alert setting](/docs/api/rest/reference/phone/methods/#operation/UpdateAnAlertSetting) | `phone:patch:alert_setting:admin` |
| [Update an alert setting](/docs/api/rest/reference/phone/ma/#operation/UpdateAnAlertSetting) | `phone:patch:alert_setting:master` |
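
The update rows in this table use the action `patch`, where most other tables use `update`. Code that classifies scopes by action needs to allow for both. A minimal sketch, assuming the action is always the second colon-separated segment; `MUTATING_ACTIONS` and `is_mutating` are hypothetical names.

```python
# Hypothetical grouping: non-read actions seen in these tables, including "patch".
MUTATING_ACTIONS = {"write", "update", "patch", "delete"}


def is_mutating(scope: str) -> bool:
    """Return True for non-read scopes; raise ValueError on an unrecognized action."""
    # Assumption: scopes follow product:action:resource[:level].
    action = scope.split(":")[1]
    if action == "read":
        return False
    if action in MUTATING_ACTIONS:
        return True
    raise ValueError(f"unrecognized action {action!r} in {scope!r}")


print(is_mutating("phone:patch:alert_setting:admin"))  # True
print(is_mutating("phone:read:alert_setting:admin"))   # False
```

For the same reason, copying scope strings from the table is safer than assembling them from a verb: `phone:update:alert_setting:admin` is not listed here.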

### Audio Library

| API Endpoint | Granular Scopes |
|--------------|-----------------|
| [Delete an audio item](/docs/api/rest/reference/phone/methods/#operation/DeleteAudioItem) | `phone:delete:audio`, `phone:delete:audio:admin` |
| [Delete an audio item](/docs/api/rest/reference/phone/ma/#operation/DeleteAudioItem) | `phone:delete:audio:master` |
| [Add audio items](/docs/api/rest/reference/phone/methods/#operation/AddAudioItem) | `phone:write:batch_audios`, `phone:write:batch_audios:admin` |
| [Add audio items](/docs/api/rest/reference/phone/ma/#operation/AddAudioItem) | `phone:write:batch_audios:master` |
| [Update an audio item](/docs/api/rest/reference/phone/methods/#operation/UpdateAudioItem) | `phone:update:audio`, `phone:update:audio:admin` |
| [Update an audio item](/docs/api/rest/reference/phone/ma/#operation/UpdateAudioItem) | `phone:update:audio:master` |
| [Add an audio item for text-to-speech conversion](/docs/api/rest/reference/phone/methods/#operation/AddAnAudio) | `phone:write:audio`, `phone:write:audio:admin` |
| [Add an audio item for text-to-speech conversion](/docs/api/rest/reference/phone/ma/#operation/AddAnAudio) | `phone:write:audio:master` |
| [Get an audio item](/docs/api/rest/reference/phone/methods/#operation/GetAudioItem) | `phone:read:audio`, `phone:read:audio:admin` |
| [Get an audio item](/docs/api/rest/reference/phone/ma/#operation/GetAudioItem) | `phone:read:audio:master` |
| [List audio items](/docs/api/rest/reference/phone/methods/#operation/ListAudioItems) | `phone:read:list_audios`, `phone:read:list_audios:admin` |
| [List audio items](/docs/api/rest/reference/phone/ma/#operation/ListAudioItems) | `phone:read:list_audios:master` |
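
Each audio operation is listed in three variants: unsuffixed, `:admin`, and `:master`. The sketch below picks the listed variant for a given level. It assumes that an unsuffixed scope is the user-level one; `pick_scope`, the two lists, and the label `"user"` are hypothetical names.

```python
from typing import Optional

# Hypothetical lists: all scopes shown for one operation across its two rows.
ADD_AUDIO_ITEM = [
    "phone:write:batch_audios",
    "phone:write:batch_audios:admin",
    "phone:write:batch_audios:master",
]
ADD_ALERT_SETTING = [
    "phone:write:alert_setting:admin",
    "phone:write:alert_setting:master",
]


def pick_scope(listed: list[str], level: str) -> Optional[str]:
    """Return the listed scope for the level, or None if the table has no such variant."""
    for scope in listed:
        parts = scope.split(":")
        # Assumption: three segments means a user-level scope with no suffix.
        suffix = parts[3] if len(parts) == 4 else "user"
        if suffix == level:
            return scope
    return None


print(pick_scope(ADD_AUDIO_ITEM, "user"))     # phone:write:batch_audios
print(pick_scope(ADD_ALERT_SETTING, "user"))  # None
```

Returning `None` instead of stripping a suffix avoids requesting a scope that the tables do not list.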

### Auto Receptionists

| API Endpoint | Granular Scopes |
|--------------|-----------------|
| [Delete a non-primary auto receptionist](/docs/api/rest/reference/phone/methods/#operation/deleteAutoReceptionist) | `phone:delete:auto_receptionist:admin` |
| [Delete a non-primary auto receptionist](/docs/api/rest/reference/phone/ma/#operation/deleteAutoReceptionist) | `phone:delete:auto_receptionist:master` |
| [Unassign all phone numbers](/docs/api/rest/reference/phone/methods/#operation/unassignAllPhoneNumsAutoReceptionist) | `phone:delete:auto_receptionist_number:admin` |
| [Unassign all phone numbers](/docs/api/rest/reference/phone/ma/#operation/unassignAllPhoneNumsAutoReceptionist) | `phone:delete:auto_receptionist_number:master` |
| [Get an auto receptionist](/docs/api/rest/reference/phone/methods/#operation/getAutoReceptionistDetail) | `phone:read:auto_receptionist:admin` |
| [Get an auto receptionist](/docs/api/rest/reference/phone/ma/#operation/getAutoReceptionistDetail) | `phone:read:auto_receptionist:master` |
| [Unassign a phone number](/docs/api/rest/reference/phone/methods/#operation/unassignAPhoneNumAutoReceptionist) | `phone:delete:auto_receptionist_number:admin` |
| [Unassign a phone number](/docs/api/rest/reference/phone/ma/#operation/unassignAPhoneNumAutoReceptionist) | `phone:delete:auto_receptionist_number:master` |
| [Update an auto receptionist policy](/docs/api/rest/reference/phone/methods/#operation/updateAutoReceptionistPolicy) | `phone:update:auto_receptionist_policy:admin` |
| [Update an auto receptionist policy](/docs/api/rest/reference/phone/ma/#operation/updateAutoReceptionistPolicy) | `phone:update:auto_receptionist_policy:master` |
| [Update an auto receptionist](/docs/api/rest/reference/phone/methods/#operation/updateAutoReceptionist) | `phone:update:auto_receptionist:admin` |
| [Update an auto receptionist](/docs/api/rest/reference/phone/ma/#operation/updateAutoReceptionist) | `phone:update:auto_receptionist:master` |
| [Add a policy subsetting](/docs/api/rest/reference/phone/methods/#operation/AddPolicy) | `phone:write:auto_receptionist_policy:admin` |
| [Add a policy subsetting](/docs/api/rest/reference/phone/ma/#operation/AddPolicy) | `phone:write:auto_receptionist_policy:master` |
| [List auto receptionists](/docs/api/rest/reference/phone/methods/#operation/listAutoReceptionists) | `phone:read:list_auto_receptionists:admin` |
| [List auto receptionists](/docs/api/rest/reference/phone/ma/#operation/listAutoReceptionists) | `phone:read:list_auto_receptionists:master` |
| [Add an auto receptionist](/docs/api/rest/reference/phone/methods/#operation/addAutoReceptionist) | `phone:write:auto_receptionist:admin` |
| [Add an auto receptionist](/docs/api/rest/reference/phone/ma/#operation/addAutoReceptionist) | `phone:write:auto_receptionist:master` |
| [Delete a policy subsetting](/docs/api/rest/reference/phone/methods/#operation/DeletePolicy) | `phone:delete:auto_receptionist_policy:admin` |
| [Delete a policy subsetting](/docs/api/rest/reference/phone/ma/#operation/DeletePolicy) | `phone:delete:auto_receptionist_policy:master` |
| [Assign phone numbers](/docs/api/rest/reference/phone/methods/#operation/assignPhoneNumbersAutoReceptionist) | `phone:write:auto_receptionist_number:admin` |
| [Assign phone numbers](/docs/api/rest/reference/phone/ma/#operation/assignPhoneNumbersAutoReceptionist) | `phone:write:auto_receptionist_number:master` |
| [Get an auto receptionist policy](/docs/api/rest/reference/phone/methods/#operation/getAutoReceptionistsPolicy) | `phone:read:auto_receptionist_policy:admin` |
| [Get an auto receptionist policy](/docs/api/rest/reference/phone/ma/#operation/getAutoReceptionistsPolicy) | `phone:read:auto_receptionist_policy:master` |
| [Update a policy subsetting](/docs/api/rest/reference/phone/methods/#operation/updatePolicy) | `phone:update:auto_receptionist_policy:admin` |
| [Update a policy subsetting](/docs/api/rest/reference/phone/ma/#operation/updatePolicy) | `phone:update:auto_receptionist_policy:master` |
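
Some scopes in this table cover more than one operation: `phone:delete:auto_receptionist_number:admin` is listed for unassigning a single number and for unassigning all numbers. Inverting the table shows what a grant may permit. A minimal sketch over five `:admin` rows; `ADMIN_SCOPE` and `operations_by_scope` are hypothetical names.

```python
from collections import defaultdict

# Hypothetical lookup: operation ID -> admin scope, copied from the table rows.
ADMIN_SCOPE = {
    "unassignAllPhoneNumsAutoReceptionist": "phone:delete:auto_receptionist_number:admin",
    "unassignAPhoneNumAutoReceptionist": "phone:delete:auto_receptionist_number:admin",
    "updateAutoReceptionistPolicy": "phone:update:auto_receptionist_policy:admin",
    "updatePolicy": "phone:update:auto_receptionist_policy:admin",
    "listAutoReceptionists": "phone:read:list_auto_receptionists:admin",
}


def operations_by_scope(table: dict[str, str]) -> dict[str, list[str]]:
    """Invert operation -> scope into scope -> operations, keeping table order."""
    index = defaultdict(list)
    for operation, scope in table.items():
        index[scope].append(operation)
    return dict(index)


index = operations_by_scope(ADMIN_SCOPE)
print(index["phone:update:auto_receptionist_policy:admin"])
# ['updateAutoReceptionistPolicy', 'updatePolicy']
```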

### Billing Account

| API Endpoint | Granular Scopes |
|--------------|-----------------|
| [Get billing account details](/docs/api/rest/reference/phone/methods/#operation/GetABillingAccount) | `phone:read:billing_account:admin` |
| [Get billing account details](/docs/api/rest/reference/phone/ma/#operation/GetABillingAccount) | `phone:read:billing_account:master` |
| [List billing accounts](/docs/api/rest/reference/phone/methods/#operation/listBillingAccount) | `phone:read:list_billing_accounts:admin` |
| [List billing accounts](/docs/api/rest/reference/phone/ma/#operation/listBillingAccount) | `phone:read:list_billing_accounts:master` |

### Blocked List

| API Endpoint | Granular Scopes |
|--------------|-----------------|
| [Update a blocked list](/docs/api/rest/reference/phone/methods/#operation/updateBlockedList) | `phone:update:blocked_list:admin` |
| [Update a blocked list](/docs/api/rest/reference/phone/ma/#operation/updateBlockedList) | `phone:update:blocked_list:master` |
| [List blocked lists](/docs/api/rest/reference/phone/methods/#operation/listBlockedList) | `phone:read:list_blocked_lists:admin` |
| [List blocked lists](/docs/api/rest/reference/phone/ma/#operation/listBlockedList) | `phone:read:list_blocked_lists:master` |
| [Create a blocked list](/docs/api/rest/reference/phone/methods/#operation/addAnumberToBlockedList) | `phone:write:blocked_list:admin` |
| [Create a blocked list](/docs/api/rest/reference/phone/ma/#operation/addAnumberToBlockedList) | `phone:write:blocked_list:master` |
| [Get blocked list details](/docs/api/rest/reference/phone/methods/#operation/getABlockedList) | `phone:read:blocked_list:admin` |
| [Get blocked list details](/docs/api/rest/reference/phone/ma/#operation/getABlockedList) | `phone:read:blocked_list:master` |
| [Delete a blocked list](/docs/api/rest/reference/phone/methods/#operation/deleteABlockedList) | `phone:delete:blocked_list:admin` |
| [Delete a blocked list](/docs/api/rest/reference/phone/ma/#operation/deleteABlockedList) | `phone:delete:blocked_list:master` |
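
Each operation here has two rows: a `methods` link paired with an `:admin` scope and an `ma` link paired with a `:master` scope. The sketch below builds, but does not send, a "List blocked lists" request for either row. The base URL, the `/phone/blocked_list` path, and the `/accounts/{accountId}` prefix for `ma` calls are assumptions that this table does not state, so confirm them against the linked endpoint pages. `list_blocked_request` is a hypothetical name.

```python
from typing import Optional
from urllib.parse import quote
from urllib.request import Request

# Assumption: API base URL and resource path.
BASE_URL = "https://api.zoom.us/v2"
PATH = "/phone/blocked_list"


def list_blocked_request(token: str, account_id: Optional[str] = None) -> tuple[Request, str]:
    """Return an unsent GET request and the scope the table lists for that variant."""
    if account_id is None:
        url = BASE_URL + PATH
        scope = "phone:read:list_blocked_lists:admin"
    else:
        # Assumption: "ma" endpoints prefix the path with /accounts/{accountId}.
        url = f"{BASE_URL}/accounts/{quote(account_id, safe='')}{PATH}"
        scope = "phone:read:list_blocked_lists:master"
    request = Request(url, headers={"Authorization": f"Bearer {token}"}, method="GET")
    return request, scope


# Placeholder token and account ID.
request, scope = list_blocked_request("ACCESS_TOKEN", account_id="ACCOUNT_ID")
print(request.full_url, scope)
```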

### Call Handling

| API Endpoint | Granular Scopes |
|--------------|-----------------|
| [Update a call handling setting](/docs/api/rest/reference/phone/methods/#operation/updateCallHandling) | `phone:update:call_handling_setting:admin` |
| [Update a call handling setting](/docs/api/rest/reference/phone/ma/#operation/updateCallHandling) | `phone:update:call_handling_setting:master` |
| [Add a call handling setting](/docs/api/rest/reference/phone/methods/#operation/addCallHandling) | `phone:write:call_handling_setting:admin` |
| [Add a call handling setting](/docs/api/rest/reference/phone/ma/#operation/addCallHandling) | `phone:write:call_handling_setting:master` |
| [Delete a call handling setting](/docs/api/rest/reference/phone/methods/#operation/deleteCallHandling) | `phone:delete:call_handling_setting:admin` |
| [Delete a call handling setting](/docs/api/rest/reference/phone/ma/#operation/deleteCallHandling) | `phone:delete:call_handling_setting:master` |
| [Get call handling settings](/docs/api/rest/reference/phone/methods/#operation/getCallHandling) | `phone:read:list_call_handling_settings:admin` |
| [Get call handling settings](/docs/api/rest/reference/phone/ma/#operation/getCallHandling) | `phone:read:list_call_handling_settings:master` |

### Call Logs

| API Endpoint | Granular Scopes |
|--------------|-----------------|
| [Get call log details](/docs/api/rest/reference/phone/methods/#operation/getCallLogDetails) | `phone:read:call_log:admin` |
| [Get call log details](/docs/api/rest/reference/phone/ma/#operation/getCallLogDetails) | `phone:read:call_log:master` |
| [Get an account's call history](/docs/api/rest/reference/phone/methods/#operation/accountCallHistory) | `phone:read:list_call_logs:admin` |
| [Get an account's call history](/docs/api/rest/reference/phone/ma/#operation/accountCallHistory) | `phone:read:list_call_logs:master` |
| [Get call history](/docs/api/rest/reference/phone/methods/#operation/getCallPath) | `phone:read:call_log:admin` |
| [Get call history](/docs/api/rest/reference/phone/ma/#operation/getCallPath) | `phone:read:call_log:master` |
| [Get call history detail](/docs/api/rest/reference/phone/methods/#operation/getCallHistoryDetail) | `phone:read:call_log:admin` |
| [Get call history detail](/docs/api/rest/reference/phone/ma/#operation/getCallHistoryDetail) | `phone:read:call_log:master` |
| [Delete a user's call log](/docs/api/rest/reference/phone/methods/#operation/deleteCallLog) | `phone:delete:call_log`, `phone:delete:call_log:admin` |
| [Delete a user's call log](/docs/api/rest/reference/phone/ma/#operation/deleteCallLog) | `phone:delete:call_log:master` |
| [Get user AI call summary detail](/docs/api/rest/reference/phone/methods/#operation/getUserAICallSummary) | `phone:read:ai_call_summary`, `phone:read:ai_call_summary:admin` |
| [Get user AI call summary detail](/docs/api/rest/reference/phone/ma/#operation/getUserAICallSummary) | `phone:read:ai_call_summary:master` |
| [Get a user's call history](/docs/api/rest/reference/phone/methods/#operation/phoneUserCallHistory) | `phone:read:list_call_logs`, `phone:read:list_call_logs:admin` |
| [Get a user's call history](/docs/api/rest/reference/phone/ma/#operation/phoneUserCallHistory) | `phone:read:list_call_logs:master` |
| [Delete a user's call history](/docs/api/rest/reference/phone/methods/#operation/deleteUserCallHistory) | `phone:delete:call_log`, `phone:delete:call_log:admin` |
| [Delete a user's call history](/docs/api/rest/reference/phone/ma/#operation/deleteUserCallHistory) | `phone:delete:call_log:master` |
| [Get an account's call logs](/docs/api/rest/reference/phone/methods/#operation/accountCallLogs) | `phone:read:list_call_logs:admin` |
| [Get an account's call logs](/docs/api/rest/reference/phone/ma/#operation/accountCallLogs) | `phone:read:list_call_logs:master` |
| [Sync a user's call history](/docs/api/rest/reference/phone/methods/#operation/syncUserCallHistory) | `phone:read:list_call_logs`, `phone:read:list_call_logs:admin` |
| [Sync a user's call history](/docs/api/rest/reference/phone/ma/#operation/syncUserCallHistory) | `phone:read:list_call_logs:master` |
| [Add a client code to a call history](/docs/api/rest/reference/phone/methods/#operation/addClientCodeToCallHistory) | `phone:update:call_log:admin` |
| [Add a client code to a call history](/docs/api/rest/reference/phone/ma/#operation/addClientCodeToCallHistory) | `phone:update:call_log:master` |
| [Sync a user's call logs](/docs/api/rest/reference/phone/methods/#operation/syncUserCallLogs) | `phone:read:list_call_logs`, `phone:read:list_call_logs:admin` |
| [Sync a user's call logs](/docs/api/rest/reference/phone/ma/#operation/syncUserCallLogs) | `phone:read:list_call_logs:master` |
| [Get a user's call logs](/docs/api/rest/reference/phone/methods/#operation/phoneUserCallLogs) | `phone:read:list_call_logs`, `phone:read:list_call_logs:admin` |
| [Get a user's call logs](/docs/api/rest/reference/phone/ma/#operation/phoneUserCallLogs) | `phone:read:list_call_logs:master` |
| [Get call element](/docs/api/rest/reference/phone/methods/#operation/getCallElement) | `phone:read:call_log:admin` |
| [Get call element](/docs/api/rest/reference/phone/ma/#operation/getCallElement) | `phone:read:call_log:master` |
| [Add a client code to a call log](/docs/api/rest/reference/phone/methods/#operation/addClientCodeToCallLog) | `phone:update:call_log:admin` |
| [Add a client code to a call log](/docs/api/rest/reference/phone/ma/#operation/addClientCodeToCallLog) | `phone:update:call_log:master` |
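
Many call log and call history operations share a scope, so an app that uses several of them may need only a few scopes. A minimal sketch that collects the distinct `:admin` scopes for a list of operations, assuming each operation needs only the scope shown in its row; `CALL_LOG_ADMIN` and `required_scopes` are hypothetical names.

```python
from collections.abc import Iterable

# Hypothetical lookup: operation ID -> admin scope, copied from the table rows.
CALL_LOG_ADMIN = {
    "getCallLogDetails": "phone:read:call_log:admin",
    "getCallPath": "phone:read:call_log:admin",
    "getCallHistoryDetail": "phone:read:call_log:admin",
    "accountCallHistory": "phone:read:list_call_logs:admin",
    "accountCallLogs": "phone:read:list_call_logs:admin",
    "addClientCodeToCallLog": "phone:update:call_log:admin",
}


def required_scopes(operations: Iterable[str]) -> list[str]:
    """Return the distinct scopes for the operations, sorted for stable output."""
    # Assumption: the scope in an operation's row is sufficient on its own.
    return sorted({CALL_LOG_ADMIN[operation] for operation in operations})


print(required_scopes(["getCallPath", "getCallHistoryDetail", "accountCallHistory"]))
# ['phone:read:call_log:admin', 'phone:read:list_call_logs:admin']
```

The table assigns the list operations and the detail operations different read scopes, so an app that does both would request both.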

### Call Queues

| API Endpoint | Granular Scopes |
|--------------|-----------------|
| [Update a call queue's policy subsetting](/docs/api/rest/reference/phone/methods/#operation/updateCQPolicySubSetting) | `phone:update:call_queue_policy:admin` |
| [Update a call queue's policy subsetting](/docs/api/rest/reference/phone/ma/#operation/updateCQPolicySubSetting) | `phone:update:call_queue_policy:master` |
| [Get call queue recordings](/docs/api/rest/reference/phone/methods/#operation/getCallQueueRecordings) | `phone:read:list_call_queue_recordings:admin` |
| [Get call queue recordings](/docs/api/rest/reference/phone/ma/#operation/getCallQueueRecordings) | `phone:read:list_call_queue_recordings:master` |
| [Assign numbers to a call queue](/docs/api/rest/reference/phone/methods/#operation/assignPhoneToCallQueue) | `phone:write:call_queue_number:admin` |
| [Assign numbers to a call queue](/docs/api/rest/reference/phone/ma/#operation/assignPhoneToCallQueue) | `phone:write:call_queue_number:master` |
| [List call queue members](/docs/api/rest/reference/phone/methods/#operation/listCallQueueMembers) | `phone:read:list_call_queue_members:admin` |
| [List call queue members](/docs/api/rest/reference/phone/ma/#operation/listCallQueueMembers) | `phone:read:list_call_queue_members:master` |
| [Unassign a member](/docs/api/rest/reference/phone/methods/#operation/unassignMemberFromCallQueue) | `phone:delete:call_queue_member:admin` |
| [Unassign a member](/docs/api/rest/reference/phone/ma/#operation/unassignMemberFromCallQueue) | `phone:delete:call_queue_member:master` |
| [List call queues](/docs/api/rest/reference/phone/methods/#operation/listCallQueues) | `phone:read:list_call_queues:admin` |
| [List call queues](/docs/api/rest/reference/phone/ma/#operation/listCallQueues) | `phone:read:list_call_queues:master` |
| [List call queue analytics](/docs/api/rest/reference/phone/methods/#operation/callqueueanalytics) | `phone:read:list_call_queues:admin` |
| [List call queue analytics](/docs/api/rest/reference/phone/ma/#operation/callqueueanalytics) | `phone:read:list_call_queues:master` |
| [Create a call queue](/docs/api/rest/reference/phone/methods/#operation/createCallQueue) | `phone:write:call_queue:admin` |
| [Create a call queue](/docs/api/rest/reference/phone/ma/#operation/createCallQueue) | `phone:write:call_queue:master` |
| [Unassign all members](/docs/api/rest/reference/phone/methods/#operation/unassignAllMembers) | `phone:delete:call_queue_member:admin` |
| [Unassign all members](/docs/api/rest/reference/phone/ma/#operation/unassignAllMembers) | `phone:delete:call_queue_member:master` |
| [Add a policy subsetting to a call queue](/docs/api/rest/reference/phone/methods/#operation/addCQPolicySubSetting) | `phone:write:call_queue_policy:admin` |
| [Add a policy subsetting to a call queue](/docs/api/rest/reference/phone/ma/#operation/addCQPolicySubSetting) | `phone:write:call_queue_policy:master` |
| [Add members to a call queue](/docs/api/rest/reference/phone/methods/#operation/addMembersToCallQueue) | `phone:write:call_queue_member:admin` |
| [Add members to a call queue](/docs/api/rest/reference/phone/ma/#operation/addMembersToCallQueue) | `phone:write:call_queue_member:master` |
| [Delete a call queue](/docs/api/rest/reference/phone/methods/#operation/deleteACallQueue) | `phone:delete:call_queue:admin` |
| [Delete a call queue](/docs/api/rest/reference/phone/ma/#operation/deleteACallQueue) | `phone:delete:call_queue:master` |
| [Unassign a phone number](/docs/api/rest/reference/phone/methods/#operation/unAssignPhoneNumCallQueue) | `phone:delete:call_queue_number:admin` |
| [Unassign a phone number](/docs/api/rest/reference/phone/ma/#operation/unAssignPhoneNumCallQueue) | `phone:delete:call_queue_number:master` |
| [Get call queue details](/docs/api/rest/reference/phone/methods/#operation/getACallQueue) | `phone:read:call_queue:admin` |
| [Get call queue details](/docs/api/rest/reference/phone/ma/#operation/getACallQueue) | `phone:read:call_queue:master` |
| [Update call queue details](/docs/api/rest/reference/phone/methods/#operation/updateCallQueue) | `phone:update:call_queue:admin` |
| [Unassign all phone numbers](/docs/api/rest/reference/phone/methods/#operation/unassignAPhoneNumCallQueue) | `phone:delete:call_queue_number:admin` |
| [Unassign all phone numbers](/docs/api/rest/reference/phone/ma/#operation/unassignAPhoneNumCallQueue) | `phone:delete:call_queue_number:master` |
| [Delete a CQ policy setting](/docs/api/rest/reference/phone/methods/#operation/removeCQPolicySubSetting) | `phone:delete:call_queue_policy:admin` |
| [Delete a CQ policy setting](/docs/api/rest/reference/phone/ma/#operation/removeCQPolicySubSetting) | `phone:delete:call_queue_policy:master` |
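
Not every operation has a `:master` row: `updateCallQueue` appears here only with its `:admin` scope. The sketch below scans table rows for operations that have no `ma` link, assuming every link ends in `/methods/#operation/<id>` or `/ma/#operation/<id>`. `LINK`, `ROWS`, and `ops_without_master` are hypothetical names.

```python
import re
from collections import defaultdict

# Assumption: row links end in /methods/#operation/<id> or /ma/#operation/<id>.
LINK = re.compile(r"/(methods|ma)/#operation/([^)]+)\)")

# Three rows copied from the Call Queues table.
ROWS = """\
| [Get call queue details](/docs/api/rest/reference/phone/methods/#operation/getACallQueue) | `phone:read:call_queue:admin` |
| [Get call queue details](/docs/api/rest/reference/phone/ma/#operation/getACallQueue) | `phone:read:call_queue:master` |
| [Update call queue details](/docs/api/rest/reference/phone/methods/#operation/updateCallQueue) | `phone:update:call_queue:admin` |
"""


def ops_without_master(markdown: str) -> list[str]:
    """Return operation IDs that never appear under an "ma" link."""
    variants = defaultdict(set)
    for line in markdown.splitlines():
        match = LINK.search(line)
        if match:  # Header and separator rows have no link and are skipped.
            kind, operation = match.groups()
            variants[operation].add(kind)
    return sorted(op for op, kinds in variants.items() if "ma" not in kinds)


print(ops_without_master(ROWS))  # ['updateCallQueue']
```

Keying on the operation ID rather than the display name matters because names such as "Unassign a phone number" repeat across tables.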

### Carrier Reseller

| API Endpoint | Granular Scopes |
|--------------|-----------------|
| [List phone numbers](/docs/api/rest/reference/phone/methods/#operation/listCRPhoneNumbers) | `phone:read:list_carrier_numbers:admin` |
| [List phone numbers](/docs/api/rest/reference/phone/ma/#operation/listCRPhoneNumbers) | `phone:read:list_carrier_numbers:master` |
| [Delete a phone number](/docs/api/rest/reference/phone/methods/#operation/deleteCRPhoneNumber) | `phone:delete:carrier_number:admin` |
| [Delete a phone number](/docs/api/rest/reference/phone/ma/#operation/deleteCRPhoneNumber) | `phone:delete:carrier_number:master` |
| [Create phone numbers](/docs/api/rest/reference/phone/methods/#operation/createCRPhoneNumbers) | `phone:write:carrier_number:admin` |
| [Create phone numbers](/docs/api/rest/reference/phone/ma/#operation/createCRPhoneNumbers) | `phone:write:carrier_number:master` |
| [Activate phone numbers](/docs/api/rest/reference/phone/methods/#operation/activeCRPhoneNumbers) | `phone:update:carrier_number:admin` |
| [Activate phone numbers](/docs/api/rest/reference/phone/ma/#operation/activeCRPhoneNumbers) | `phone:update:carrier_number:master` |

### Common Areas

| API Endpoint | Granular Scopes |
|--------------|-----------------|
| [Assign phone numbers to a common area](/docs/api/rest/reference/phone/methods/#operation/assignPhoneNumbersToCommonArea) | `phone:write:common_area_number:admin` |
| [Assign phone numbers to a common area](/docs/api/rest/reference/phone/ma/#operation/assignPhoneNumbersToCommonArea) | `phone:write:common_area_number:master` |
| [Add a common area](/docs/api/rest/reference/phone/methods/#operation/addCommonArea) | `phone:write:common_area:admin` |
| [Add a common area](/docs/api/rest/reference/phone/ma/#operation/addCommonArea) | `phone:write:common_area:master` |
| [Assign calling plans to a common area](/docs/api/rest/reference/phone/methods/#operation/assignCallingPlansToCommonArea) | `phone:write:common_area_calling_plan:admin` |
| [Assign calling plans to a common area](/docs/api/rest/reference/phone/ma/#operation/assignCallingPlansToCommonArea) | `phone:write:common_area_calling_plan:master` |
| [List common areas](/docs/api/rest/reference/phone/methods/#operation/listCommonAreas) | `phone:read:common_area:admin` |
| [List common areas](/docs/api/rest/reference/phone/ma/#operation/listCommonAreas) | `phone:read:common_area:master` |
| [Delete common area setting](/docs/api/rest/reference/phone/methods/#operation/deleteCommonAreaSetting) | `phone:delete:common_area_setting:admin` |
| [Delete common area setting](/docs/api/rest/reference/phone/ma/#operation/deleteCommonAreaSetting) | `phone:delete:common_area_setting:master` |
| [Apply template to common areas](/docs/api/rest/reference/phone/methods/#operation/ApplyTemplatetoCommonAreas) | `phone:write:apply_template_to_common_areas:admin` |
| [Apply template to common areas](/docs/api/rest/reference/phone/ma/#operation/ApplyTemplatetoCommonAreas) | `phone:write:apply_template_to_common_areas:master` |
| [Delete a common area](/docs/api/rest/reference/phone/methods/#operation/deleteCommonArea) | `phone:delete:common_area:admin` |
| [Delete a common area](/docs/api/rest/reference/phone/ma/#operation/deleteCommonArea) | `phone:delete:common_area:master` |
| [Get common area details](/docs/api/rest/reference/phone/methods/#operation/getACommonArea) | `phone:read:common_area:admin` |
| [Get common area details](/docs/api/rest/reference/phone/ma/#operation/getACommonArea) | `phone:read:common_area:master` |
| [Get common area settings](/docs/api/rest/reference/phone/methods/#operation/getCommonAreaSettings) | `phone:read:list_common_area_settings:admin` |
| [Get common area settings](/docs/api/rest/reference/phone/ma/#operation/getCommonAreaSettings) | `phone:read:list_common_area_settings:master` |
| [Unassign a calling plan from the common area](/docs/api/rest/reference/phone/methods/#operation/unassignCallingPlansFromCommonArea) | `phone:delete:common_area_calling_plan:admin` |
| [Unassign a calling plan from the common area](/docs/api/rest/reference/phone/ma/#operation/unassignCallingPlansFromCommonArea) | `phone:delete:common_area_calling_plan:master` |
| [Add common area setting](/docs/api/rest/reference/phone/methods/#operation/AddCommonAreaSetting) | `phone:write:common_area_setting:admin` |
| [Add common area setting](/docs/api/rest/reference/phone/ma/#operation/AddCommonAreaSetting) | `phone:write:common_area_setting:master` |
| [List activation codes](/docs/api/rest/reference/phone/methods/#operation/listActivationCodes) | `phone:read:list_common_area_activation_codes:admin` |
| [List activation codes](/docs/api/rest/reference/phone/ma/#operation/listActivationCodes) | `phone:read:list_common_area_activation_codes:master` |
| [Generate activation codes for common areas](/docs/api/rest/reference/phone/methods/#operation/Generateactivationcodesforcommonareas) | `phone:write:common_area:admin` |
| [Generate activation codes for common areas](/docs/api/rest/reference/phone/ma/#operation/Generateactivationcodesforcommonareas) | `phone:write:common_area:master` |
| [Unassign phone numbers from common area](/docs/api/rest/reference/phone/methods/#operation/unassignPhoneNumbersFromCommonArea) | `phone:delete:common_area_number:admin` |
| [Unassign phone numbers from common area](/docs/api/rest/reference/phone/ma/#operation/unassignPhoneNumbersFromCommonArea) | `phone:delete:common_area_number:master` |
| [Update common area](/docs/api/rest/reference/phone/methods/#operation/updateCommonArea) | `phone:update:common_area:admin` |
| [Update common area](/docs/api/rest/reference/phone/ma/#operation/updateCommonArea) | `phone:update:common_area:master` |
| [Update common area PIN code](/docs/api/rest/reference/phone/methods/#operation/UpdateCommonAreaPinCode) | `phone:update:common_area:admin` |
| [Update common area PIN code](/docs/api/rest/reference/phone/ma/#operation/UpdateCommonAreaPinCode) | `phone:update:common_area:master` |
| [Update common area setting](/docs/api/rest/reference/phone/methods/#operation/UpdateCommonAreaSetting) | `phone:update:common_area_setting:admin` |
| [Update common area setting](/docs/api/rest/reference/phone/ma/#operation/UpdateCommonAreaSetting) | `phone:update:common_area_setting:master` |
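
Several Common Areas endpoints share a scope, so a workflow usually needs fewer scopes than it has API calls. This minimal sketch collapses a list of operations into a de-duplicated scope list. The operation IDs and scopes come from the table; `scopes_for` and the sample workflow are hypothetical.

```python
# Operation ID -> scope without its access-level suffix (subset of the table).
COMMON_AREA_SCOPES = {
    "addCommonArea": "phone:write:common_area",
    "Generateactivationcodesforcommonareas": "phone:write:common_area",
    "assignPhoneNumbersToCommonArea": "phone:write:common_area_number",
    "listCommonAreas": "phone:read:common_area",
    "getACommonArea": "phone:read:common_area",
}


def scopes_for(operations, level="admin"):
    """Hypothetical helper: unique, sorted scopes needed for `operations`."""
    if level not in ("admin", "master"):
        raise ValueError(f"unsupported level: {level}")
    # The set comprehension drops scopes shared by several operations.
    return sorted({f"{COMMON_AREA_SCOPES[op]}:{level}" for op in operations})


# Hypothetical workflow that calls all five operations: three scopes cover it.
workflow = list(COMMON_AREA_SCOPES)
print(scopes_for(workflow))
```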

### Dashboard

| API Endpoint | Granular Scopes |
|--------------|-----------------|
| [List detectable personal location users](/docs/api/rest/reference/phone/methods/#operation/listUserDetectablePersonalLocation) | `phone:read:detectable_personal_location:admin` |
| [List detectable personal location users](/docs/api/rest/reference/phone/ma/#operation/listUserDetectablePersonalLocation) | `phone:read:detectable_personal_location:master` |
| [List real-time location for users](/docs/api/rest/reference/phone/methods/#operation/listUserRealtimeLocation) | `phone:read:realtime_location_users:admin` |
| [List real-time location for users](/docs/api/rest/reference/phone/ma/#operation/listUserRealtimeLocation) | `phone:read:realtime_location_users:master` |
| [List real-time location for IP phones](/docs/api/rest/reference/phone/methods/#operation/listPhoneRealtimelocation) | `phone:read:realtime_location_devices:admin` |
| [List real-time location for IP phones](/docs/api/rest/reference/phone/ma/#operation/listPhoneRealtimelocation) | `phone:read:realtime_location_devices:master` |
| [List default emergency address users](/docs/api/rest/reference/phone/methods/#operation/listUserDefaultEmergencyAddress) | `phone:read:default_emergency_address:admin` |
| [List default emergency address users](/docs/api/rest/reference/phone/ma/#operation/listUserDefaultEmergencyAddress) | `phone:read:default_emergency_address:master` |
| [List users' permission for location sharing](/docs/api/rest/reference/phone/methods/#operation/listUserLocationSharingPermission) | `phone:read:location_sharing_permission:admin` |
| [List users' permission for location sharing](/docs/api/rest/reference/phone/ma/#operation/listUserLocationSharingPermission) | `phone:read:location_sharing_permission:master` |
| [List nomadic emergency services users](/docs/api/rest/reference/phone/methods/#operation/listUserNomadicEmergencyServices) | `phone:read:nomadic_emergency_services:admin` |
| [List nomadic emergency services users](/docs/api/rest/reference/phone/ma/#operation/listUserNomadicEmergencyServices) | `phone:read:nomadic_emergency_services:master` |
| [Get call QoS](/docs/api/rest/reference/phone/methods/#operation/getCallQoS) | `phone:read:call_qos:admin` |
| [Get call QoS](/docs/api/rest/reference/phone/ma/#operation/getCallQoS) | `phone:read:call_qos:master` |
| [Get call details from call log](/docs/api/rest/reference/phone/methods/#operation/getCallLogMetricsDetails) | `phone:read:call_log:admin` |
| [Get call details from call log](/docs/api/rest/reference/phone/ma/#operation/getCallLogMetricsDetails) | `phone:read:call_log:master` |
| [List past call metrics](/docs/api/rest/reference/phone/methods/#operation/listPastCallMetrics) | `phone:read:list_call_logs:admin` |
| [List past call metrics](/docs/api/rest/reference/phone/ma/#operation/listPastCallMetrics) | `phone:read:list_call_logs:master` |
| [List call logs](/docs/api/rest/reference/phone/methods/#operation/listCallLogsMetrics) | `phone:read:list_call_logs:admin` |
| [List call logs](/docs/api/rest/reference/phone/ma/#operation/listCallLogsMetrics) | `phone:read:list_call_logs:master` |
| [List tracked locations](/docs/api/rest/reference/phone/methods/#operation/listTrackedLocations) | `phone:read:list_tracked_locations:admin` |
| [List tracked locations](/docs/api/rest/reference/phone/ma/#operation/listTrackedLocations) | `phone:read:list_tracked_locations:master` |
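
Listing call logs, reading one call's details, and reading its QoS each map to a different scope in this table. This sketch checks a token's granted scopes before making those calls. It assumes the grant arrives as a space-delimited `scope` string (the OAuth 2.0 convention) and that scopes match by exact string; `missing_scopes` and the sample grant are hypothetical.

```python
def missing_scopes(granted, required):
    """Hypothetical helper: entries of `required` absent from the grant."""
    # Assumption: `granted` is a space-delimited string, matched exactly.
    have = set(granted.split())
    return [scope for scope in required if scope not in have]


required = [
    "phone:read:list_call_logs:admin",  # List call logs
    "phone:read:call_log:admin",        # Get call details from call log
    "phone:read:call_qos:admin",        # Get call QoS
]

# Hypothetical grant that only covers the list endpoint.
granted = "phone:read:list_call_logs:admin"
print(missing_scopes(granted, required))
# ['phone:read:call_log:admin', 'phone:read:call_qos:admin']
```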

### Device Line Keys

| API Endpoint | Granular Scopes |
|--------------|-----------------|
| [Get device line keys information](/docs/api/rest/reference/phone/methods/#operation/listDeviceLineKeySetting) | `phone:read:device_line_keys`, `phone:read:device_line_keys:admin` |
| [Get device line keys information](/docs/api/rest/reference/phone/ma/#operation/listDeviceLineKeySetting) | `phone:read:device_line_keys:master` |
| [Batch update device line key position](/docs/api/rest/reference/phone/methods/#operation/batchUpdateDeviceLineKeySetting) | `phone:update:device_line_keys`, `phone:update:device_line_keys:admin` |
| [Batch update device line key position](/docs/api/rest/reference/phone/ma/#operation/batchUpdateDeviceLineKeySetting) | `phone:update:device_line_keys:master` |
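
These rows show all three scope forms: no suffix, `:admin`, and `:master`. A minimal sketch for splitting a scope into its parts follows. The field names (`product`, `action`, `resource`, `level`) and the `"user"` label for suffix-less scopes are assumptions inferred from the strings above, not official terminology.

```python
from typing import NamedTuple


class Scope(NamedTuple):
    """Hypothetical field names inferred from the scope strings."""
    product: str
    action: str
    resource: str
    level: str


def parse_scope(text):
    """Hypothetical helper: split a colon-delimited scope into a Scope."""
    parts = text.split(":")
    if len(parts) == 3:
        parts.append("user")  # Assumption: no suffix means user level.
    if len(parts) != 4:
        raise ValueError(f"unexpected scope format: {text}")
    return Scope(*parts)


print(parse_scope("phone:read:device_line_keys").level)           # user
print(parse_scope("phone:update:device_line_keys:master").level)  # master
```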

### Dial by Name Directory

| API Endpoint | Granular Scopes |
|--------------|-----------------|
| [Delete users from a directory](/docs/api/rest/reference/phone/methods/#operation/DeleteUsersFromDirectory) | `phone:delete:directory:admin` |
| [Delete users from a directory](/docs/api/rest/reference/phone/ma/#operation/DeleteUsersFromDirectory) | `phone:delete:directory:master` |
| [Delete users from a directory of a site](/docs/api/rest/reference/phone/methods/#operation/DeleteUsersFromDirectoryBySite) | `phone:delete:directory:admin` |
| [Delete users from a directory of a site](/docs/api/rest/reference/phone/ma/#operation/DeleteUsersFromDirectoryBySite) | `phone:delete:directory:master` |
| [List users in directory](/docs/api/rest/reference/phone/methods/#operation/ListUsersFromDirectory) | `phone:read:directory:admin` |
| [List users in directory](/docs/api/rest/reference/phone/ma/#operation/ListUsersFromDirectory) | `phone:read:directory:master` |
| [List users in a directory by site](/docs/api/rest/reference/phone/methods/#operation/ListUsersFromDirectoryBySite) | `phone:read:directory:admin` |
| [List users in a directory by site](/docs/api/rest/reference/phone/ma/#operation/ListUsersFromDirectoryBySite) | `phone:read:directory:master` |
| [Add users to a directory](/docs/api/rest/reference/phone/methods/#operation/AddUsersToDirectory) | `phone:write:directory:admin` |
| [Add users to a directory](/docs/api/rest/reference/phone/ma/#operation/AddUsersToDirectory) | `phone:write:directory:master` |
| [Add users to a directory of a site](/docs/api/rest/reference/phone/methods/#operation/AddUsersToDirectoryBySite) | `phone:write:directory:admin` |
| [Add users to a directory of a site](/docs/api/rest/reference/phone/ma/#operation/AddUsersToDirectoryBySite) | `phone:write:directory:master` |

### Emergency Addresses

| API Endpoint | Granular Scopes |
|--------------|-----------------|
| [Update an emergency address](/docs/api/rest/reference/phone/methods/#operation/updateEmergencyAddress) | `phone:update:emergency_address:admin` |
| [Update an emergency address](/docs/api/rest/reference/phone/ma/#operation/updateEmergencyAddress) | `phone:update:emergency_address:master` |
| [Delete an emergency address](/docs/api/rest/reference/phone/methods/#operation/deleteEmergencyAddress) | `phone:delete:emergency_address:admin` |
| [Delete an emergency address](/docs/api/rest/reference/phone/ma/#operation/deleteEmergencyAddress) | `phone:delete:emergency_address:master` |
| [List emergency addresses](/docs/api/rest/reference/phone/methods/#operation/listEmergencyAddresses) | `phone:read:list_emergency_addresses:admin` |
| [List emergency addresses](/docs/api/rest/reference/phone/ma/#operation/listEmergencyAddresses) | `phone:read:list_emergency_addresses:master` |
| [Add an emergency address](/docs/api/rest/reference/phone/methods/#operation/addEmergencyAddress) | `phone:write:emergency_address:admin` |
| [Add an emergency address](/docs/api/rest/reference/phone/ma/#operation/addEmergencyAddress) | `phone:write:emergency_address:master` |
| [Get emergency address details](/docs/api/rest/reference/phone/methods/#operation/getEmergencyAddress) | `phone:read:emergency_address:admin` |
| [Get emergency address details](/docs/api/rest/reference/phone/ma/#operation/getEmergencyAddress) | `phone:read:emergency_address:master` |
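
Each endpoint appears twice, once with an `:admin` scope and once with a `:master` scope. This sketch pairs the "List emergency addresses" request with the matching scope and builds the request without sending it. The base URL, the `/phone/emergency_addresses` path, and the `/accounts/{accountId}` prefix for master-account calls are assumptions, so confirm them against the linked reference pages; the function name, token, and account ID are hypothetical.

```python
from urllib.parse import quote
from urllib.request import Request

API_BASE = "https://api.zoom.us/v2"  # Assumption: verify in the API reference.


def list_addresses_request(token, sub_account_id=None):
    """Hypothetical helper: return (unsent request, scope it should need)."""
    if sub_account_id is None:
        prefix, level = "", "admin"
    else:
        # Assumption: master calls address a sub account via this path prefix.
        prefix, level = "/accounts/" + quote(sub_account_id, safe=""), "master"
    request = Request(
        f"{API_BASE}{prefix}/phone/emergency_addresses",  # Assumed path.
        headers={"Authorization": f"Bearer {token}"},
    )
    return request, f"phone:read:list_emergency_addresses:{level}"


req, scope = list_addresses_request("EXAMPLE_TOKEN", "EXAMPLE_ACCOUNT")
print(req.full_url, scope)
```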

### Emergency Service Locations

| API Endpoint | Granular Scopes |
|--------------|-----------------|
| [List emergency service locations](/docs/api/rest/reference/phone/methods/#operation/listLocations) | `phone:read:list_emergency_locations:admin` |
| [List emergency service locations](/docs/api/rest/reference/phone/ma/#operation/listLocations) | `phone:read:list_emergency_locations:master` |
| [Delete an emergency location](/docs/api/rest/reference/phone/methods/#operation/deleteLocation) | `phone:delete:emergency_location:admin` |
| [Delete an emergency location](/docs/api/rest/reference/phone/ma/#operation/deleteLocation) | `phone:delete:emergency_location:master` |
| [Batch add emergency service locations](/docs/api/rest/reference/phone/methods/#operation/batchAddLocations) | `phone:write:batch_emergency_locations:admin` |
| [Batch add emergency service locations](/docs/api/rest/reference/phone/ma/#operation/batchAddLocations) | `phone:write:batch_emergency_locations:master` |
| [Update emergency service location](/docs/api/rest/reference/phone/methods/#operation/updateLocation) | `phone:update:emergency_location:admin` |
| [Update emergency service location](/docs/api/rest/reference/phone/ma/#operation/updateLocation) | `phone:update:emergency_location:master` |
| [Add an emergency service location](/docs/api/rest/reference/phone/methods/#operation/addLocation) | `phone:write:emergency_location:admin` |
| [Add an emergency service location](/docs/api/rest/reference/phone/ma/#operation/addLocation) | `phone:write:emergency_location:master` |
| [Get emergency service location details](/docs/api/rest/reference/phone/methods/#operation/getLocation) | `phone:read:emergency_location:admin` |
| [Get emergency service location details](/docs/api/rest/reference/phone/ma/#operation/getLocation) | `phone:read:emergency_location:master` |

### External Contacts

| API Endpoint | Granular Scopes |
|--------------|-----------------|
| [List external contacts](/docs/api/rest/reference/phone/methods/#operation/listExternalContacts) | `phone:read:list_external_contacts:admin` |
| [List external contacts](/docs/api/rest/reference/phone/ma/#operation/listExternalContacts) | `phone:read:list_external_contacts:master` |
| [Add an external contact](/docs/api/rest/reference/phone/methods/#operation/addExternalContact) | `phone:write:external_contact:admin` |
| [Add an external contact](/docs/api/rest/reference/phone/ma/#operation/addExternalContact) | `phone:write:external_contact:master` |
| [Update external contact](/docs/api/rest/reference/phone/methods/#operation/updateExternalContact) | `phone:update:external_contact:admin` |
| [Update external contact](/docs/api/rest/reference/phone/ma/#operation/updateExternalContact) | `phone:update:external_contact:master` |
| [Delete an external contact](/docs/api/rest/reference/phone/methods/#operation/deleteAExternalContact) | `phone:delete:external_contact:admin` |
| [Delete an external contact](/docs/api/rest/reference/phone/ma/#operation/deleteAExternalContact) | `phone:delete:external_contact:master` |
| [Get external contact details](/docs/api/rest/reference/phone/methods/#operation/getAExternalContact) | `phone:read:external_contact:admin` |
| [Get external contact details](/docs/api/rest/reference/phone/ma/#operation/getAExternalContact) | `phone:read:external_contact:master` |

### Fax

| API Endpoint | Granular Scopes |
|--------------|-----------------|
| [Get an extension's fax logs](/docs/api/rest/reference/phone/methods/#operation/Getuser'sfaxlogs) | `phone:read:list_fax_log`, `phone:read:list_fax_log:admin` |
| [Get an extension's fax logs](/docs/api/rest/reference/phone/ma/#operation/Getuser'sfaxlogs) | `phone:read:list_fax_log:master` |
| [Download fax file](/docs/api/rest/reference/phone/methods/#operation/Downloadfaxfile) | `phone:read:fax_log`, `phone:read:fax_log:admin` |
| [Download fax file](/docs/api/rest/reference/phone/ma/#operation/Downloadfaxfile) | `phone:read:fax_log:master` |
| [Get an account's fax logs](/docs/api/rest/reference/phone/methods/#operation/GetAccount'sFaxLogs) | `phone:read:list_fax_log:admin` |
| [Get an account's fax logs](/docs/api/rest/reference/phone/ma/#operation/GetAccount'sFaxLogs) | `phone:read:list_fax_log:master` |
| [Get fax log details](/docs/api/rest/reference/phone/methods/#operation/GetFaxLogDetails) | `phone:read:list_fax_log:admin` |
| [Get fax log details](/docs/api/rest/reference/phone/ma/#operation/GetFaxLogDetails) | `phone:read:list_fax_log:master` |
| [Send fax](/docs/api/rest/reference/phone/methods/#operation/SendEFax) | `phone:write:send_fax`, `phone:write:send_fax:admin` |
| [Send fax](/docs/api/rest/reference/phone/ma/#operation/SendEFax) | `phone:write:send_fax:master` |
| [Upload fax file](/docs/api/rest/reference/phone/methods/#operation/UploadFaxFiles) | `phone:write:send_fax`, `phone:write:send_fax:admin` |
| [Upload fax file](/docs/api/rest/reference/phone/ma/#operation/UploadFaxFiles) | `phone:write:send_fax:master` |
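
Some Fax rows list two scopes while others list only the `:admin` form. This sketch reports which operations a given grant covers, assuming that any one scope in a row is sufficient. The operation IDs and scopes come from the table; `allowed_operations` and the sample grant are hypothetical.

```python
# Operation ID -> scopes listed in its non-master row (subset of the table).
FAX_SCOPES = {
    "Getuser'sfaxlogs": {"phone:read:list_fax_log", "phone:read:list_fax_log:admin"},
    "GetFaxLogDetails": {"phone:read:list_fax_log:admin"},
    "Downloadfaxfile": {"phone:read:fax_log", "phone:read:fax_log:admin"},
    "SendEFax": {"phone:write:send_fax", "phone:write:send_fax:admin"},
    "UploadFaxFiles": {"phone:write:send_fax", "phone:write:send_fax:admin"},
}


def allowed_operations(granted):
    """Hypothetical helper: sorted operations covered by the `granted` set."""
    # Assumption: holding any one listed scope is enough (non-empty overlap).
    return sorted(op for op, accepted in FAX_SCOPES.items() if accepted & granted)


# Hypothetical grant containing only suffix-less scopes.
grant = {"phone:read:list_fax_log", "phone:write:send_fax"}
print(allowed_operations(grant))
```

Under that assumption, the sample grant leaves out `GetFaxLogDetails` (its row lists only the `:admin` scope) and `Downloadfaxfile` (it uses the separate `fax_log` scope).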

### Firmware Update Rules

| API Endpoint | Granular Scopes |
|--------------|-----------------|
| [Get firmware update rule information](/docs/api/rest/reference/phone/methods/#operation/GetFirmwareRuleDetail) | `phone:read:firmware_update_rule:admin` |
| [Get firmware update rule information](/docs/api/rest/reference/phone/ma/#operation/GetFirmwareRuleDetail) | `phone:read:firmware_update_rule:master` |
| [Delete firmware update rule](/docs/api/rest/reference/phone/methods/#operation/DeleteFirmwareUpdateRule) | `phone:delete:firmware_update_rule:admin` |
| [Delete firmware update rule](/docs/api/rest/reference/phone/ma/#operation/DeleteFirmwareUpdateRule) | `phone:delete:firmware_update_rule:master` |
| [List firmware update rules](/docs/api/rest/reference/phone/methods/#operation/ListFirmwareRules) | `phone:read:list_firmware_update_rules:admin` |
| [List firmware update rules](/docs/api/rest/reference/phone/ma/#operation/ListFirmwareRules) | `phone:read:list_firmware_update_rules:master` |
| [Update firmware update rule](/docs/api/rest/reference/phone/methods/#operation/UpdateFirmwareRule) | `phone:update:firmware_update_rule:admin` |
| [Update firmware update rule](/docs/api/rest/reference/phone/ma/#operation/UpdateFirmwareRule) | `phone:update:firmware_update_rule:master` |
| [Add a firmware update rule](/docs/api/rest/reference/phone/methods/#operation/AddFirmwareRule) | `phone:write:firmware_update_rule:admin` |
| [Add a firmware update rule](/docs/api/rest/reference/phone/ma/#operation/AddFirmwareRule) | `phone:write:firmware_update_rule:master` |
| [List updatable firmware](/docs/api/rest/reference/phone/methods/#operation/ListFirmwares) | `phone:read:list_firmwares:admin` |
| [List updatable firmware](/docs/api/rest/reference/phone/ma/#operation/ListFirmwares) | `phone:read:list_firmwares:master` |

### Group Call Pickup

| API Endpoint | Granular Scopes |
|--------------|-----------------|
| [Update the group call pickup information](/docs/api/rest/reference/phone/methods/#operation/updateGCP) | `phone:update:call_pickup_group:admin` |
| [Update the group call pickup information](/docs/api/rest/reference/phone/ma/#operation/updateGCP) | `phone:update:call_pickup_group:master` |
| [List call pickup group members](/docs/api/rest/reference/phone/methods/#operation/listGCPMembers) | `phone:read:call_pickup_group_member:admin` |
| [List call pickup group members](/docs/api/rest/reference/phone/ma/#operation/listGCPMembers) | `phone:read:call_pickup_group_member:master` |
| [List group call pickup objects](/docs/api/rest/reference/phone/methods/#operation/listGCP) | `phone:read:list_call_pickup_groups:admin` |
| [List group call pickup objects](/docs/api/rest/reference/phone/ma/#operation/listGCP) | `phone:read:list_call_pickup_groups:master` |
| [Delete group call pickup objects](/docs/api/rest/reference/phone/methods/#operation/deleteGCP) | `phone:delete:call_pickup_group:admin` |
| [Delete group call pickup objects](/docs/api/rest/reference/phone/ma/#operation/deleteGCP) | `phone:delete:call_pickup_group:master` |
| [Add a group call pickup object](/docs/api/rest/reference/phone/methods/#operation/addGCP) | `phone:write:call_pickup_group:admin` |
| [Add a group call pickup object](/docs/api/rest/reference/phone/ma/#operation/addGCP) | `phone:write:call_pickup_group:master` |
| [Get call pickup group by ID](/docs/api/rest/reference/phone/methods/#operation/GetGCP) | `phone:read:call_pickup_group:admin` |
| [Get call pickup group by ID](/docs/api/rest/reference/phone/ma/#operation/GetGCP) | `phone:read:call_pickup_group:master` |
| [Add members to a call pickup group](/docs/api/rest/reference/phone/methods/#operation/addGCPMembers) | `phone:write:call_pickup_group_member:admin` |
| [Add members to a call pickup group](/docs/api/rest/reference/phone/ma/#operation/addGCPMembers) | `phone:write:call_pickup_group_member:master` |
| [Remove members from call pickup group](/docs/api/rest/reference/phone/methods/#operation/removeGCPMembers) | `phone:delete:call_pickup_group_member:admin` |
| [Remove members from call pickup group](/docs/api/rest/reference/phone/ma/#operation/removeGCPMembers) | `phone:delete:call_pickup_group_member:master` |

### Groups

| API Endpoint | Granular Scopes |
|--------------|-----------------|
| [Get group policy details](/docs/api/rest/reference/phone/methods/#operation/GetGroupPolicyDetails) | `phone:read:group_policy:admin` |
| [Get group policy details](/docs/api/rest/reference/phone/ma/#operation/GetGroupPolicyDetails) | `phone:read:group_policy:master` |
| [Get group phone settings](/docs/api/rest/reference/phone/methods/#operation/getGroupPhoneSettings) | `phone:read:group_setting:admin` |
| [Get group phone settings](/docs/api/rest/reference/phone/ma/#operation/getGroupPhoneSettings) | `phone:read:group_setting:master` |
| [Update group policy](/docs/api/rest/reference/phone/methods/#operation/updateGroupPolicy) | `phone:update:group_policy:admin` |
| [Update group policy](/docs/api/rest/reference/phone/ma/#operation/updateGroupPolicy) | `phone:update:group_policy:master` |

### IVR

| API Endpoint | Granular Scopes |
|--------------|-----------------|
| [Get auto receptionist IVR](/docs/api/rest/reference/phone/methods/#operation/getAutoReceptionistIVR) | `phone:read:auto_receptionist_ivr:admin` |
| [Get auto receptionist IVR](/docs/api/rest/reference/phone/ma/#operation/getAutoReceptionistIVR) | `phone:read:auto_receptionist_ivr:master` |
| [Update auto receptionist IVR](/docs/api/rest/reference/phone/methods/#operation/updateAutoReceptionistIVR) | `phone:update:auto_receptionist_ivr:admin` |
| [Update auto receptionist IVR](/docs/api/rest/reference/phone/ma/#operation/updateAutoReceptionistIVR) | `phone:update:auto_receptionist_ivr:master` |

### Inbound Blocked List

| API Endpoint | Granular Scopes |
|--------------|-----------------|
| [Delete an extension's inbound block rule](/docs/api/rest/reference/phone/methods/#operation/DeleteExtensiontLevelInboundBlockRules) | `phone:delete:extension_inbound_block_rule`, `phone:delete:extension_inbound_block_rule:admin` |
| [Delete an extension's inbound block rule](/docs/api/rest/reference/phone/ma/#operation/DeleteExtensiontLevelInboundBlockRules) | `phone:delete:extension_inbound_block_rule:master` |
| [Add an account's inbound block rule](/docs/api/rest/reference/phone/methods/#operation/AddAccountLevelInboundBlockRules) | `phone:write:inbound_block_rule:admin` |
| [Add an account's inbound block rule](/docs/api/rest/reference/phone/ma/#operation/AddAccountLevelInboundBlockRules) | `phone:write:inbound_block_rule:master` |
| [Delete an account's inbound block rule](/docs/api/rest/reference/phone/methods/#operation/DeleteAccountLevelInboundBlockRules) | `phone:delete:inbound_block_rule:admin` |
| [Delete an account's inbound block rule](/docs/api/rest/reference/phone/ma/#operation/DeleteAccountLevelInboundBlockRules) | `phone:delete:inbound_block_rule:master` |
| [Mark a phone number as blocked for all extensions](/docs/api/rest/reference/phone/methods/#operation/MarkPhoneNumberAsBlockedForAllExtensions) | `phone:update:inbound_blocked_for_all:admin` |
| [Mark a phone number as blocked for all extensions](/docs/api/rest/reference/phone/ma/#operation/MarkPhoneNumberAsBlockedForAllExtensions) | `phone:update:inbound_blocked_for_all:master` |
| [List an account's inbound block rules](/docs/api/rest/reference/phone/methods/#operation/ListAccountLevelInboundBlockRules) | `phone:read:list_inbound_block_rules:admin` |
| [List an account's inbound block rules](/docs/api/rest/reference/phone/ma/#operation/ListAccountLevelInboundBlockRules) | `phone:read:list_inbound_block_rules:master` |
| [List an extension's inbound block rules](/docs/api/rest/reference/phone/methods/#operation/ListExtensionLevelInboundBlockRules) | `phone:read:list_extension_inbound_block_rules`, `phone:read:list_extension_inbound_block_rules:admin` |
| [List an extension's inbound block rules](/docs/api/rest/reference/phone/ma/#operation/ListExtensionLevelInboundBlockRules) | `phone:read:list_extension_inbound_block_rules:master` |
| [Delete an account's inbound blocked statistics](/docs/api/rest/reference/phone/methods/#operation/DeleteAccountLevelInboundBlockedStatistics) | `phone:delete:extension_inbound_block_rule_stat:admin` |
| [Delete an account's inbound blocked statistics](/docs/api/rest/reference/phone/ma/#operation/DeleteAccountLevelInboundBlockedStatistics) | `phone:delete:extension_inbound_block_rule_stat:master` |
| [Update an account's inbound block rule](/docs/api/rest/reference/phone/methods/#operation/UpdateAccountLevelInboundBlockRule) | `phone:update:inbound_block_rule:admin` |
| [Update an account's inbound block rule](/docs/api/rest/reference/phone/ma/#operation/UpdateAccountLevelInboundBlockRule) | `phone:update:inbound_block_rule:master` |
| [Add an extension's inbound block rule](/docs/api/rest/reference/phone/methods/#operation/AddExtensiontLevelInboundBlockRules) | `phone:write:extension_inbound_block_rule`, `phone:write:extension_inbound_block_rule:admin` |
| [Add an extension's inbound block rule](/docs/api/rest/reference/phone/ma/#operation/AddExtensiontLevelInboundBlockRules) | `phone:write:extension_inbound_block_rule:master` |
| [List an account's inbound blocked statistics](/docs/api/rest/reference/phone/methods/#operation/ListAccountLevelInboundBlockedStatistics) | `phone:read:list_extension_inbound_block_rules_stat:admin` |
| [List an account's inbound blocked statistics](/docs/api/rest/reference/phone/ma/#operation/ListAccountLevelInboundBlockedStatistics) | `phone:read:list_extension_inbound_block_rules_stat:master` |
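
Scope names cannot always be guessed from endpoint titles: the account-level blocked statistics endpoints use scopes whose names contain `extension_inbound_block_rule`. Reading scopes from the rows avoids that mistake. This is a minimal parsing sketch, assuming rows keep the `| [title](link) | scopes |` layout and that `/ma/` in a link marks the master-account variant; `parse_row` and its output keys are hypothetical.

```python
import re

# Captures the link target and the scope cell of one table row.
ROW = re.compile(r"\[[^\]]+\]\((?P<url>[^)]+)\)\s*\|(?P<cell>[^|]*)\|")


def parse_row(line):
    """Hypothetical helper: row -> dict, or None for header/divider lines."""
    match = ROW.search(line)
    if match is None:
        return None
    url = match["url"]
    return {
        "operation": url.rsplit("/", 1)[-1],  # Text after "#operation/".
        "master": "/ma/" in url,              # Assumption: /ma/ marks master.
        "scopes": re.findall(r"`([^`]+)`", match["cell"]),
    }


row = (
    "| [List an account's inbound blocked statistics]"
    "(/docs/api/rest/reference/phone/ma/#operation/"
    "ListAccountLevelInboundBlockedStatistics) "
    "| `phone:read:list_extension_inbound_block_rules_stat:master` |"
)
print(parse_row(row))
```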

### Line Keys

| API Endpoint | Granular Scopes |
|--------------|-----------------|
| [Get line key position and settings information](/docs/api/rest/reference/phone/methods/#operation/listLineKeySetting) | `phone:read:line_keys`, `phone:read:line_keys:admin` |
| [Get line key position and settings information](/docs/api/rest/reference/phone/ma/#operation/listLineKeySetting) | `phone:read:line_keys:master` |
| [Delete a line key setting](/docs/api/rest/reference/phone/methods/#operation/DeleteLineKey) | `phone:delete:line_keys`, `phone:delete:line_keys:admin` |
| [Delete a line key setting](/docs/api/rest/reference/phone/ma/#operation/DeleteLineKey) | `phone:delete:line_keys:master` |
| [Batch update line key position and settings information](/docs/api/rest/reference/phone/methods/#operation/BatchUpdateLineKeySetting) | `phone:update:line_keys`, `phone:update:line_keys:admin` |
| [Batch update line key position and settings information](/docs/api/rest/reference/phone/ma/#operation/BatchUpdateLineKeySetting) | `phone:update:line_keys:master` |

### Monitoring Groups

| API Endpoint | Granular Scopes |
|--------------|-----------------|
| [Remove all monitors or monitored members from a monitoring group](/docs/api/rest/reference/phone/methods/#operation/removeMembers) | `phone:delete:monitoring_group_member:admin` |
| [Remove all monitors or monitored members from a monitoring group](/docs/api/rest/reference/phone/ma/#operation/removeMembers) | `phone:delete:monitoring_group_member:master` |
| [Get members of a monitoring group](/docs/api/rest/reference/phone/methods/#operation/listMembers) | `phone:read:list_monitoring_group_members:admin` |
| [Get members of a monitoring group](/docs/api/rest/reference/phone/ma/#operation/listMembers) | `phone:read:list_monitoring_group_members:master` |
| [Add members to a monitoring group](/docs/api/rest/reference/phone/methods/#operation/addMembers) | `phone:write:monitoring_group_member:admin` |
| [Add members to a monitoring group](/docs/api/rest/reference/phone/ma/#operation/addMembers) | `phone:write:monitoring_group_member:master` |
| [Delete a monitoring group](/docs/api/rest/reference/phone/methods/#operation/deleteMonitoringGroup) | `phone:delete:monitoring_group:admin` |
| [Delete a monitoring group](/docs/api/rest/reference/phone/ma/#operation/deleteMonitoringGroup) | `phone:delete:monitoring_group:master` |
| [Get monitoring group by ID](/docs/api/rest/reference/phone/methods/#operation/getMonitoringGroupById) | `phone:read:monitoring_group:admin` |
| [Get monitoring group by ID](/docs/api/rest/reference/phone/ma/#operation/getMonitoringGroupById) | `phone:read:monitoring_group:master` |
| [Create a monitoring group](/docs/api/rest/reference/phone/methods/#operation/createMonitoringGroup) | `phone:write:monitoring_group:admin` |
| [Create a monitoring group](/docs/api/rest/reference/phone/ma/#operation/createMonitoringGroup) | `phone:write:monitoring_group:master` |
| [Get a list of monitoring groups on an account](/docs/api/rest/reference/phone/methods/#operation/listMonitoringGroup) | `phone:read:list_monitoring_groups:admin` |
| [Get a list of monitoring groups on an account](/docs/api/rest/reference/phone/ma/#operation/listMonitoringGroup) | `phone:read:list_monitoring_groups:master` |
| [Remove a member from a monitoring group](/docs/api/rest/reference/phone/methods/#operation/removeMember) | `phone:delete:monitoring_group_member:admin` |
| [Remove a member from a monitoring group](/docs/api/rest/reference/phone/ma/#operation/removeMember) | `phone:delete:monitoring_group_member:master` |
| [Update a monitoring group](/docs/api/rest/reference/phone/methods/#operation/updateMonitoringGroup) | `phone:update:monitoring_group:admin` |
| [Update a monitoring group](/docs/api/rest/reference/phone/ma/#operation/updateMonitoringGroup) | `phone:update:monitoring_group:master` |
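
One scope can cover more than one endpoint: `phone:delete:monitoring_group_member:admin` is listed both for removing a single member and for removing all monitors or monitored members. This sketch inverts part of the table to show what each scope covers, which may help when reviewing an app's requested scopes. The operation IDs and scopes come from the table; `operations_by_scope` is hypothetical.

```python
from collections import defaultdict

# Operation ID -> admin scope (subset of the table).
MONITORING_SCOPES = {
    "removeMember": "phone:delete:monitoring_group_member:admin",
    "removeMembers": "phone:delete:monitoring_group_member:admin",
    "addMembers": "phone:write:monitoring_group_member:admin",
    "listMembers": "phone:read:list_monitoring_group_members:admin",
}


def operations_by_scope(table):
    """Hypothetical helper: invert operation -> scope into scope -> operations."""
    index = defaultdict(list)
    for operation, scope in sorted(table.items()):
        index[scope].append(operation)
    return dict(index)


index = operations_by_scope(MONITORING_SCOPES)
print(index["phone:delete:monitoring_group_member:admin"])
# ['removeMember', 'removeMembers']
```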

### Outbound Calling

| API Endpoint | Granular Scopes |
|--------------|-----------------|
| [Add common-area-level outbound calling exception rule](/docs/api/rest/reference/phone/methods/#operation/AddCommonAreaOutboundCallingExceptionRule) | `phone:write:common_area_outbound_calling_rule:admin` |
| [Add common-area-level outbound calling exception rule](/docs/api/rest/reference/phone/ma/#operation/AddCommonAreaOutboundCallingExceptionRule) | `phone:write:common_area_outbound_calling_rule:master` |
| [Get site-level outbound calling countries and regions](/docs/api/rest/reference/phone/methods/#operation/GetSiteOutboundCallingCountriesAndRegions) | `phone:read:site_outbound_calling_rule:admin` |
| [Get site-level outbound calling countries and regions](/docs/api/rest/reference/phone/ma/#operation/GetSiteOutboundCallingCountriesAndRegions) | `phone:read:site_outbound_calling_rule:master` |
| [Get account-level outbound calling countries and regions](/docs/api/rest/reference/phone/methods/#operation/GetAccountOutboundCallingCountriesAndRegions) | `phone:read:list_outbound_calling_rules:admin` |
| [Get account-level outbound calling countries and regions](/docs/api/rest/reference/phone/ma/#operation/GetAccountOutboundCallingCountriesAndRegions) | `phone:read:list_outbound_calling_rules:master` |
| [Update user-level outbound calling countries or regions](/docs/api/rest/reference/phone/methods/#operation/UpdateUserOutboundCallingCountriesOrRegions) | `phone:update:user_outbound_calling_rule:admin` |
| [Update user-level outbound calling countries or regions](/docs/api/rest/reference/phone/ma/#operation/UpdateUserOutboundCallingCountriesOrRegions) | `phone:update:user_outbound_calling_rule:master` |
| [Add user-level outbound calling exception rule](/docs/api/rest/reference/phone/methods/#operation/AddUserOutboundCallingExceptionRule) | `phone:write:user_outbound_calling_rule:admin` |
| [Add user-level outbound calling exception rule](/docs/api/rest/reference/phone/ma/#operation/AddUserOutboundCallingExceptionRule) | `phone:write:user_outbound_calling_rule:master` |
| [Delete site-level outbound calling exception rule](/docs/api/rest/reference/phone/methods/#operation/deleteSiteOutboundCallingExceptionRule) | `phone:delete:site_outbound_calling_rule:admin` |
| [Delete site-level outbound calling exception rule](/docs/api/rest/reference/phone/ma/#operation/deleteSiteOutboundCallingExceptionRule) | `phone:delete:site_outbound_calling_rule:master` |
| [Update site-level outbound calling countries or regions](/docs/api/rest/reference/phone/methods/#operation/UpdateSiteOutboundCallingCountriesOrRegions) | `phone:update:site_outbound_calling_rule:admin` |
| [Update site-level outbound calling countries or regions](/docs/api/rest/reference/phone/ma/#operation/UpdateSiteOutboundCallingCountriesOrRegions) | `phone:update:site_outbound_calling_rule:master` |
| [Delete account-level outbound calling exception rule](/docs/api/rest/reference/phone/methods/#operation/deleteAccountOutboundCallingExceptionRule) | `phone:delete:outbound_calling_rule:admin` |
| [Delete account-level outbound calling exception rule](/docs/api/rest/reference/phone/ma/#operation/deleteAccountOutboundCallingExceptionRule) | `phone:delete:outbound_calling_rule:master` |
| [List site-level outbound calling exception rules](/docs/api/rest/reference/phone/methods/#operation/listSiteOutboundCallingExceptionRule) | `phone:read:site_outbound_calling_rule:admin` |
| [List site-level outbound calling exception rules](/docs/api/rest/reference/phone/ma/#operation/listSiteOutboundCallingExceptionRule) | `phone:read:site_outbound_calling_rule:master` |
| [Add site-level outbound calling exception rule](/docs/api/rest/reference/phone/methods/#operation/AddSiteOutboundCallingExceptionRule) | `phone:write:site_outbound_calling_rule:admin` |
| [Add site-level outbound calling exception rule](/docs/api/rest/reference/phone/ma/#operation/AddSiteOutboundCallingExceptionRule) | `phone:write:site_outbound_calling_rule:master` |
| [Update user level outbound calling exception rule](/docs/api/rest/reference/phone/methods/#operation/UpdateUserOutboundCallingExceptionRule) | `phone:update:user_outbound_calling_rule:admin` |
| [Update user level outbound calling exception rule](/docs/api/rest/reference/phone/ma/#operation/UpdateUserOutboundCallingExceptionRule) | `phone:update:user_outbound_calling_rule:master` |
| [Update common area level outbound calling countries or regions](/docs/api/rest/reference/phone/methods/#operation/UpdateCommonAreaOutboundCallingCountriesOrRegions) | `phone:update:common_area_outbound_calling_rule:admin` |
| [Update common area level outbound calling countries or regions](/docs/api/rest/reference/phone/ma/#operation/UpdateCommonAreaOutboundCallingCountriesOrRegions) | `phone:update:common_area_outbound_calling_rule:master` |
| [Update account level outbound calling exception rule](/docs/api/rest/reference/phone/methods/#operation/UpdateAccountOutboundCallingExceptionRule) | `phone:update:outbound_calling_rule:admin` |
| [Update account level outbound calling exception rule](/docs/api/rest/reference/phone/ma/#operation/UpdateAccountOutboundCallingExceptionRule) | `phone:update:outbound_calling_rule:master` |
| [Add account level outbound calling exception rule](/docs/api/rest/reference/phone/methods/#operation/AddAccountOutboundCallingExceptionRule) | `phone:write:outbound_calling_rule:admin` |
| [Add account level outbound calling exception rule](/docs/api/rest/reference/phone/ma/#operation/AddAccountOutboundCallingExceptionRule) | `phone:write:outbound_calling_rule:master` |
| [Update account level outbound calling countries or regions](/docs/api/rest/reference/phone/methods/#operation/UpdateAccountOutboundCallingCountriesOrRegions) | `phone:update:outbound_calling_rule:admin` |
| [Update account level outbound calling countries or regions](/docs/api/rest/reference/phone/ma/#operation/UpdateAccountOutboundCallingCountriesOrRegions) | `phone:update:outbound_calling_rule:master` |
| [Get user level outbound calling countries and regions](/docs/api/rest/reference/phone/methods/#operation/GetUserOutboundCallingCountriesAndRegions) | `phone:read:user_outbound_calling_rule:admin` |
| [Get user level outbound calling countries and regions](/docs/api/rest/reference/phone/ma/#operation/GetUserOutboundCallingCountriesAndRegions) | `phone:read:user_outbound_calling_rule:master` |
| [List account level outbound calling exception rules](/docs/api/rest/reference/phone/methods/#operation/listAccountOutboundCallingExceptionRule) | `phone:read:list_outbound_calling_rules:admin` |
| [List account level outbound calling exception rules](/docs/api/rest/reference/phone/ma/#operation/listAccountOutboundCallingExceptionRule) | `phone:read:list_outbound_calling_rules:master` |
| [Delete common area level outbound calling exception rule](/docs/api/rest/reference/phone/methods/#operation/deleteCommonAreaOutboundCallingExceptionRule) | `phone:delete:common_area_outbound_calling_rule:admin` |
| [Delete common area level outbound calling exception rule](/docs/api/rest/reference/phone/ma/#operation/deleteCommonAreaOutboundCallingExceptionRule) | `phone:delete:common_area_outbound_calling_rule:master` |
| [List common area level outbound calling exception rules](/docs/api/rest/reference/phone/methods/#operation/listCommonAreaOutboundCallingExceptionRule) | `phone:read:common_area_outbound_calling_rule:admin` |
| [List common area level outbound calling exception rules](/docs/api/rest/reference/phone/ma/#operation/listCommonAreaOutboundCallingExceptionRule) | `phone:read:common_area_outbound_calling_rule:master` |
| [Delete user level outbound calling exception rule](/docs/api/rest/reference/phone/methods/#operation/deleteUserOutboundCallingExceptionRule) | `phone:delete:user_outbound_calling_rule:admin` |
| [Delete user level outbound calling exception rule](/docs/api/rest/reference/phone/ma/#operation/deleteUserOutboundCallingExceptionRule) | `phone:delete:user_outbound_calling_rule:master` |
| [Update common area level outbound calling exception rule](/docs/api/rest/reference/phone/methods/#operation/UpdateCommonAreaOutboundCallingExceptionRule) | `phone:update:common_area_outbound_calling_rule:admin` |
| [Update common area level outbound calling exception rule](/docs/api/rest/reference/phone/ma/#operation/UpdateCommonAreaOutboundCallingExceptionRule) | `phone:update:common_area_outbound_calling_rule:master` |
| [Get common area level outbound calling countries and regions](/docs/api/rest/reference/phone/methods/#operation/GetCommonAreaOutboundCallingCountriesAndRegions) | `phone:read:common_area_outbound_calling_rule:admin` |
| [Get common area level outbound calling countries and regions](/docs/api/rest/reference/phone/ma/#operation/GetCommonAreaOutboundCallingCountriesAndRegions) | `phone:read:common_area_outbound_calling_rule:master` |
| [Update site level outbound calling exception rule](/docs/api/rest/reference/phone/methods/#operation/UpdateSiteOutboundCallingExceptionRule) | `phone:update:site_outbound_calling_rule:admin` |
| [Update site level outbound calling exception rule](/docs/api/rest/reference/phone/ma/#operation/UpdateSiteOutboundCallingExceptionRule) | `phone:update:site_outbound_calling_rule:master` |
| [List user level outbound calling exception rules](/docs/api/rest/reference/phone/methods/#operation/listUserOutboundCallingExceptionRule) | `phone:read:user_outbound_calling_rule:admin` |
| [List user level outbound calling exception rules](/docs/api/rest/reference/phone/ma/#operation/listUserOutboundCallingExceptionRule) | `phone:read:user_outbound_calling_rule:master` |
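
The Outbound Calling scopes follow a regular pattern of action, level, and suffix, with two exceptions at the account level: there is no level prefix, and reads use `list_outbound_calling_rules`. A minimal sketch of that pattern, derived only from the rows in this table. The helper `outbound_calling_scope` is hypothetical and is not part of any Zoom SDK.

```python
LEVELS = ("account", "site", "user", "common_area")
ACTIONS = ("read", "write", "update", "delete")
TIERS = ("admin", "master")


# Hypothetical helper: mirrors the naming pattern of the Outbound Calling table only.
def outbound_calling_scope(action: str, level: str, tier: str = "admin") -> str:
    if action not in ACTIONS or level not in LEVELS or tier not in TIERS:
        raise ValueError(f"unsupported combination: {action}, {level}, {tier}")
    if level == "account":
        # Account-level scopes have no level prefix, and reads use a plural "list_" resource.
        resource = "list_outbound_calling_rules" if action == "read" else "outbound_calling_rule"
    else:
        resource = f"{level}_outbound_calling_rule"
    return f"phone:{action}:{resource}:{tier}"


print(outbound_calling_scope("write", "site"))
# phone:write:site_outbound_calling_rule:admin
print(outbound_calling_scope("read", "account", "master"))
# phone:read:list_outbound_calling_rules:master
```

At each level, the "countries or regions" endpoints and the "exception rule" endpoints share the same read and update scopes, so the helper does not distinguish between them.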

### Phone Devices

| API Endpoint | Granular Scopes |
|--------------|-----------------|
| [List smartphones](/docs/api/rest/reference/phone/methods/#operation/ListSmartphones) | `phone:read:list_devices:admin` |
| [List smartphones](/docs/api/rest/reference/phone/ma/#operation/ListSmartphones) | `phone:read:list_devices:master` |
| [Assign an entity to a device](/docs/api/rest/reference/phone/methods/#operation/addExtensionsToADevice) | `phone:write:device_extension:admin` |
| [Assign an entity to a device](/docs/api/rest/reference/phone/ma/#operation/addExtensionsToADevice) | `phone:write:device_extension:master` |
| [Reboot a desk phone](/docs/api/rest/reference/phone/methods/#operation/rebootPhoneDevice) | `phone:write:reboot_device:admin` |
| [Reboot a desk phone](/docs/api/rest/reference/phone/ma/#operation/rebootPhoneDevice) | `phone:write:reboot_device:master` |
| [Delete a device](/docs/api/rest/reference/phone/methods/#operation/deleteADevice) | `phone:delete:device:admin` |
| [Delete a device](/docs/api/rest/reference/phone/ma/#operation/deleteADevice) | `phone:delete:device:master` |
| [Update provision template of a device](/docs/api/rest/reference/phone/methods/#operation/updateProvisionTemplateToDevice) | `phone:update:device_provision_template:admin` |
| [Update provision template of a device](/docs/api/rest/reference/phone/ma/#operation/updateProvisionTemplateToDevice) | `phone:update:device_provision_template:master` |
| [List devices](/docs/api/rest/reference/phone/methods/#operation/listPhoneDevices) | `phone:read:list_devices:admin` |
| [List devices](/docs/api/rest/reference/phone/ma/#operation/listPhoneDevices) | `phone:read:list_devices:master` |
| [Sync desk phones](/docs/api/rest/reference/phone/methods/#operation/syncPhoneDevice) | `phone:write:sync_device:admin` |
| [Sync desk phones](/docs/api/rest/reference/phone/ma/#operation/syncPhoneDevice) | `phone:write:sync_device:master` |
| [Add a device](/docs/api/rest/reference/phone/methods/#operation/addPhoneDevice) | `phone:write:device:admin` |
| [Add a device](/docs/api/rest/reference/phone/ma/#operation/addPhoneDevice) | `phone:write:device:master` |
| [Get device details](/docs/api/rest/reference/phone/methods/#operation/getADevice) | `phone:read:device:admin` |
| [Get device details](/docs/api/rest/reference/phone/ma/#operation/getADevice) | `phone:read:device:master` |
| [Update a device](/docs/api/rest/reference/phone/methods/#operation/updateADevice) | `phone:update:device:admin` |
| [Update a device](/docs/api/rest/reference/phone/ma/#operation/updateADevice) | `phone:update:device:master` |
| [Unassign an entity from the device](/docs/api/rest/reference/phone/methods/#operation/deleteExtensionFromADevice) | `phone:delete:device_extension:admin` |
| [Unassign an entity from the device](/docs/api/rest/reference/phone/ma/#operation/deleteExtensionFromADevice) | `phone:delete:device_extension:master` |
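
Two device endpoints share a scope, so the set an app needs can be smaller than the list of endpoints it calls. A minimal sketch that collapses a list of operation IDs (the last segment of each link) into the distinct scopes they require. The mapping covers only a subset of this table, and `DEVICE_SCOPES` and `scopes_for` are hypothetical names.

```python
from collections.abc import Iterable

# Hypothetical lookup: operation ID -> scope without its :admin or :master suffix.
# Only a subset of the Phone Devices rows is included.
DEVICE_SCOPES = {
    "ListSmartphones": "phone:read:list_devices",
    "listPhoneDevices": "phone:read:list_devices",
    "getADevice": "phone:read:device",
    "addPhoneDevice": "phone:write:device",
    "addExtensionsToADevice": "phone:write:device_extension",
    "rebootPhoneDevice": "phone:write:reboot_device",
}


def scopes_for(operations: Iterable[str], tier: str = "admin") -> list[str]:
    # The set removes duplicates; sorting keeps the output stable for diffs and reviews.
    return sorted({f"{DEVICE_SCOPES[op]}:{tier}" for op in operations})


print(scopes_for(["ListSmartphones", "listPhoneDevices", "rebootPhoneDevice"]))
# ['phone:read:list_devices:admin', 'phone:write:reboot_device:admin']
```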

### Phone Numbers

| API Endpoint | Granular Scopes |
|--------------|-----------------|
| [Update a phone number](/docs/api/rest/reference/phone/methods/#operation/updatePhoneNumberDetails) | `phone:update:number:admin` |
| [Update a phone number](/docs/api/rest/reference/phone/ma/#operation/updatePhoneNumberDetails) | `phone:update:number:master` |
| [Update a site's unassigned phone numbers](/docs/api/rest/reference/phone/methods/#operation/updateSiteForUnassignedPhoneNumbers) | `phone:update:site_number:admin` |
| [Update a site's unassigned phone numbers](/docs/api/rest/reference/phone/ma/#operation/updateSiteForUnassignedPhoneNumbers) | `phone:update:site_number:master` |
| [Assign a phone number to a user](/docs/api/rest/reference/phone/methods/#operation/assignPhoneNumber) | `phone:write:user_number`, `phone:write:user_number:admin` |
| [Assign a phone number to a user](/docs/api/rest/reference/phone/ma/#operation/assignPhoneNumber) | `phone:write:user_number:master` |
| [Add BYOC phone numbers](/docs/api/rest/reference/phone/methods/#operation/addBYOCNumber) | `phone:write:byo_carrier_number:admin` |
| [Add BYOC phone numbers](/docs/api/rest/reference/phone/ma/#operation/addBYOCNumber) | `phone:write:byo_carrier_number:master` |
| [Delete unassigned phone numbers](/docs/api/rest/reference/phone/methods/#operation/deleteUnassignedPhoneNumbers) | `phone:delete:number:admin` |
| [Delete unassigned phone numbers](/docs/api/rest/reference/phone/ma/#operation/deleteUnassignedPhoneNumbers) | `phone:delete:number:master` |
| [Unassign a phone number](/docs/api/rest/reference/phone/methods/#operation/UnassignPhoneNumber) | `phone:delete:user_number`, `phone:delete:user_number:admin` |
| [Unassign a phone number](/docs/api/rest/reference/phone/ma/#operation/UnassignPhoneNumber) | `phone:delete:user_number:master` |
| [Get a phone number](/docs/api/rest/reference/phone/methods/#operation/getPhoneNumberDetails) | `phone:read:numbers:admin` |
| [Get a phone number](/docs/api/rest/reference/phone/ma/#operation/getPhoneNumberDetails) | `phone:read:numbers:master` |
| [List phone numbers](/docs/api/rest/reference/phone/methods/#operation/listAccountPhoneNumbers) | `phone:read:list_numbers:admin` |
| [List phone numbers](/docs/api/rest/reference/phone/ma/#operation/listAccountPhoneNumbers) | `phone:read:list_numbers:master` |
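
Some rows, such as assigning or unassigning a user's number, list two scopes. A minimal pre-flight check, assuming that either listed scope is enough on its own and that the granted scopes arrive as the space-delimited `scope` string defined by OAuth 2.0. `ACCEPTED` and `can_call` are hypothetical names.

```python
# Hypothetical lookup: operation ID -> scopes listed on its /methods/ row.
ACCEPTED = {
    "assignPhoneNumber": {"phone:write:user_number", "phone:write:user_number:admin"},
    "UnassignPhoneNumber": {"phone:delete:user_number", "phone:delete:user_number:admin"},
    "getPhoneNumberDetails": {"phone:read:numbers:admin"},
    "listAccountPhoneNumbers": {"phone:read:list_numbers:admin"},
}


def can_call(operation: str, granted: str) -> bool:
    # Assumption: any one of the listed scopes is sufficient.
    # Whole-token matching avoids treating a scope as granted because it is a prefix of another.
    return not ACCEPTED[operation].isdisjoint(granted.split())


granted = "phone:write:user_number phone:read:list_numbers:admin"
print(can_call("assignPhoneNumber", granted))      # True
print(can_call("getPhoneNumberDetails", granted))  # False
```

Copy scope strings exactly: reading a single number uses the plural `phone:read:numbers`, while updating or deleting one uses the singular `number`.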

### Phone Plans

| API Endpoint | Granular Scopes |
|--------------|-----------------|
| [List plan information](/docs/api/rest/reference/phone/methods/#operation/listPhonePlans) | `phone:read:list_calling_plans:admin` |
| [List plan information](/docs/api/rest/reference/phone/ma/#operation/listPhonePlans) | `phone:read:list_calling_plans:master` |
| [List calling plans](/docs/api/rest/reference/phone/methods/#operation/listCallingPlans) | `phone:read:list_calling_plans:admin` |
| [List calling plans](/docs/api/rest/reference/phone/ma/#operation/listCallingPlans) | `phone:read:list_calling_plans:master` |

### Phone Roles

| API Endpoint | Granular Scopes |
|--------------|-----------------|
| [Update a phone role](/docs/api/rest/reference/phone/methods/#operation/UpdatePhoneRole) | `phone:update:role:admin` |
| [Update a phone role](/docs/api/rest/reference/phone/ma/#operation/UpdatePhoneRole) | `phone:update:role:master` |
| [List phone roles](/docs/api/rest/reference/phone/methods/#operation/ListPhoneRoles) | `phone:read:list_roles:admin` |
| [List phone roles](/docs/api/rest/reference/phone/ma/#operation/ListPhoneRoles) | `phone:read:list_roles:master` |
| [Add members to roles](/docs/api/rest/reference/phone/methods/#operation/AddRoleMembers) | `phone:write:role_member:admin` |
| [Add members to roles](/docs/api/rest/reference/phone/ma/#operation/AddRoleMembers) | `phone:write:role_member:master` |
| [Add phone role targets](/docs/api/rest/reference/phone/methods/#operation/AddPhoneRoleTargets) | `phone:write:role:admin` |
| [Add phone role targets](/docs/api/rest/reference/phone/ma/#operation/AddPhoneRoleTargets) | `phone:write:role:master` |
| [Delete phone role targets](/docs/api/rest/reference/phone/methods/#operation/DeletePhoneRoleTargets) | `phone:delete:role:admin` |
| [Delete phone role targets](/docs/api/rest/reference/phone/ma/#operation/DeletePhoneRoleTargets) | `phone:delete:role:master` |
| [List phone role targets](/docs/api/rest/reference/phone/methods/#operation/ListPhoneRoleTargets) | `phone:read:list_roles:admin` |
| [List phone role targets](/docs/api/rest/reference/phone/ma/#operation/ListPhoneRoleTargets) | `phone:read:list_roles:master` |
| [Delete a phone role](/docs/api/rest/reference/phone/methods/#operation/DeletePhoneRole) | `phone:delete:role:admin` |
| [Delete a phone role](/docs/api/rest/reference/phone/ma/#operation/DeletePhoneRole) | `phone:delete:role:master` |
| [Duplicate a phone role](/docs/api/rest/reference/phone/methods/#operation/DuplicatePhoneRole) | `phone:write:role:admin` |
| [Duplicate a phone role](/docs/api/rest/reference/phone/ma/#operation/DuplicatePhoneRole) | `phone:write:role:master` |
| [Delete members in a role](/docs/api/rest/reference/phone/methods/#operation/DelRoleMembers) | `phone:delete:role_member:admin` |
| [Delete members in a role](/docs/api/rest/reference/phone/ma/#operation/DelRoleMembers) | `phone:delete:role_member:master` |
| [List members in a role](/docs/api/rest/reference/phone/methods/#operation/ListRoleMembers) | `phone:read:role_member:admin` |
| [List members in a role](/docs/api/rest/reference/phone/ma/#operation/ListRoleMembers) | `phone:read:role_member:master` |
| [Get role information](/docs/api/rest/reference/phone/methods/#operation/getRoleInformation) | `phone:read:role:admin` |
| [Get role information](/docs/api/rest/reference/phone/ma/#operation/getRoleInformation) | `phone:read:role:master` |
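
One role scope can cover more than one endpoint, which matters when reviewing what a grant allows. A minimal sketch that inverts a subset of this table to show every operation listed under a scope. `ROLE_ROWS` and `operations_by_scope` are hypothetical names.

```python
from collections import defaultdict

# Hypothetical data: (operation ID, scope) pairs copied from a subset of the admin rows.
ROLE_ROWS = [
    ("AddPhoneRoleTargets", "phone:write:role:admin"),
    ("DuplicatePhoneRole", "phone:write:role:admin"),
    ("DeletePhoneRoleTargets", "phone:delete:role:admin"),
    ("DeletePhoneRole", "phone:delete:role:admin"),
    ("ListPhoneRoles", "phone:read:list_roles:admin"),
    ("ListPhoneRoleTargets", "phone:read:list_roles:admin"),
    ("getRoleInformation", "phone:read:role:admin"),
]


def operations_by_scope(rows: list[tuple[str, str]]) -> dict[str, list[str]]:
    # Group operation IDs under the scope they list, preserving row order.
    index: defaultdict[str, list[str]] = defaultdict(list)
    for operation, scope in rows:
        index[scope].append(operation)
    return dict(index)


print(operations_by_scope(ROLE_ROWS)["phone:delete:role:admin"])
# ['DeletePhoneRoleTargets', 'DeletePhoneRole']
```

An app that only needs to remove role targets requests the same scope that is listed for deleting the role itself.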

### Private Directory

| API Endpoint | Granular Scopes |
|--------------|-----------------|
| [Remove a member from a private directory](/docs/api/rest/reference/phone/methods/#operation/removeAMemberFromAPrivateDirectory) | `phone:delete:private_directory_member:admin` |
| [Remove a member from a private directory](/docs/api/rest/reference/phone/ma/#operation/removeAMemberFromAPrivateDirectory) | `phone:delete:private_directory_member:master` |
| [Add members to a private directory](/docs/api/rest/reference/phone/methods/#operation/addMembersToAPrivateDirectory) | `phone:write:private_directory_member:admin` |
| [Add members to a private directory](/docs/api/rest/reference/phone/ma/#operation/addMembersToAPrivateDirectory) | `phone:write:private_directory_member:master` |
| [Update a private directory member](/docs/api/rest/reference/phone/methods/#operation/updateAPrivateDirectoryMember) | `phone:update:private_directory_member:admin` |
| [Update a private directory member](/docs/api/rest/reference/phone/ma/#operation/updateAPrivateDirectoryMember) | `phone:update:private_directory_member:master` |
| [List private directory members](/docs/api/rest/reference/phone/methods/#operation/listPrivateDirectoryMembers) | `phone:read:list_private_directory_members:admin` |
| [List private directory members](/docs/api/rest/reference/phone/ma/#operation/listPrivateDirectoryMembers) | `phone:read:list_private_directory_members:master` |

### Provider Exchange

| API Endpoint | Granular Scopes |
|--------------|-----------------|
| [List carrier peering phone numbers](/docs/api/rest/reference/phone/methods/#operation/listCarrierPeeringPhoneNumbers) | `phone:read:list_peering_numbers:admin` |
| [List carrier peering phone numbers](/docs/api/rest/reference/phone/ma/#operation/listCarrierPeeringPhoneNumbers) | `phone:read:list_peering_numbers:master` |
| [Update peering phone numbers](/docs/api/rest/reference/phone/methods/#operation/updatePeeringPhoneNumbers) | `phone:update:peering_number:admin` |
| [Update peering phone numbers](/docs/api/rest/reference/phone/ma/#operation/updatePeeringPhoneNumbers) | `phone:update:peering_number:master` |
| [Add peering phone numbers](/docs/api/rest/reference/phone/methods/#operation/addPeeringPhoneNumbers) | `phone:write:peering_number:admin` |
| [Add peering phone numbers](/docs/api/rest/reference/phone/ma/#operation/addPeeringPhoneNumbers) | `phone:write:peering_number:master` |
| [List peering phone numbers](/docs/api/rest/reference/phone/methods/#operation/listPeeringPhoneNumbers) | `phone:read:list_peering_numbers:admin` |
| [List peering phone numbers](/docs/api/rest/reference/phone/ma/#operation/listPeeringPhoneNumbers) | `phone:read:list_peering_numbers:master` |
| [Remove peering phone numbers](/docs/api/rest/reference/phone/methods/#operation/deletePeeringPhoneNumbers) | `phone:delete:peering_number:admin` |
| [Remove peering phone numbers](/docs/api/rest/reference/phone/ma/#operation/deletePeeringPhoneNumbers) | `phone:delete:peering_number:master` |

### Provision Templates

| API Endpoint | Granular Scopes |
|--------------|-----------------|
| [List provision templates](/docs/api/rest/reference/phone/methods/#operation/listAccountProvisionTemplate) | `phone:read:list_provision_templates:admin` |
| [List provision templates](/docs/api/rest/reference/phone/ma/#operation/listAccountProvisionTemplate) | `phone:read:list_provision_templates:master` |
| [Delete a provision template](/docs/api/rest/reference/phone/methods/#operation/deleteProvisionTemplate) | `phone:delete:provision_template:admin` |
| [Delete a provision template](/docs/api/rest/reference/phone/ma/#operation/deleteProvisionTemplate) | `phone:delete:provision_template:master` |
| [Update a provision template](/docs/api/rest/reference/phone/methods/#operation/updateProvisionTemplate) | `phone:update:provision_template:admin` |
| [Update a provision template](/docs/api/rest/reference/phone/ma/#operation/updateProvisionTemplate) | `phone:update:provision_template:master` |
| [Get a provision template](/docs/api/rest/reference/phone/methods/#operation/GetProvisionTemplate) | `phone:read:provision_template:admin` |
| [Get a provision template](/docs/api/rest/reference/phone/ma/#operation/GetProvisionTemplate) | `phone:read:provision_template:master` |
| [Add a provision template](/docs/api/rest/reference/phone/methods/#operation/addProvisionTemplate) | `phone:write:provision_template:admin` |
| [Add a provision template](/docs/api/rest/reference/phone/ma/#operation/addProvisionTemplate) | `phone:write:provision_template:master` |

### Recordings

| API Endpoint | Granular Scopes |
|--------------|-----------------|
| [Update auto delete field](/docs/api/rest/reference/phone/methods/#operation/UpdateAutoDeleteField) | `phone:update:call_recording`, `phone:update:call_recording:admin` |
| [Update auto delete field](/docs/api/rest/reference/phone/ma/#operation/UpdateAutoDeleteField) | `phone:update:call_recording:master` |
| [Update recording status](/docs/api/rest/reference/phone/methods/#operation/UpdateRecordingStatus) | `phone:update:call_recording`, `phone:update:call_recording:admin` |
| [Update recording status](/docs/api/rest/reference/phone/ma/#operation/UpdateRecordingStatus) | `phone:update:call_recording:master` |
| [Delete a call recording](/docs/api/rest/reference/phone/methods/#operation/deleteCallRecording) | `phone:delete:call_recording`, `phone:delete:call_recording:admin` |
| [Delete a call recording](/docs/api/rest/reference/phone/ma/#operation/deleteCallRecording) | `phone:delete:call_recording:master` |
| [Get recording by call ID](/docs/api/rest/reference/phone/methods/#operation/getPhoneRecordingsByCallIdOrCallLogId) | `phone:read:call_recording`, `phone:read:call_recording:admin` |
| [Get recording by call ID](/docs/api/rest/reference/phone/ma/#operation/getPhoneRecordingsByCallIdOrCallLogId) | `phone:read:call_recording:master` |
| [Get user's recordings](/docs/api/rest/reference/phone/methods/#operation/phoneUserRecordings) | `phone:read:list_recordings`, `phone:read:list_recordings:admin` |
| [Get user's recordings](/docs/api/rest/reference/phone/ma/#operation/phoneUserRecordings) | `phone:read:list_recordings:master` |
| [Download a phone recording transcript](/docs/api/rest/reference/phone/methods/#operation/phoneDownloadRecordingTranscript) | `phone:read:recording_transcript`, `phone:read:recording_transcript:admin` |
| [Download a phone recording transcript](/docs/api/rest/reference/phone/ma/#operation/phoneDownloadRecordingTranscript) | `phone:read:recording_transcript:master` |
| [Download a phone recording](/docs/api/rest/reference/phone/methods/#operation/phoneDownloadRecordingFile) | `phone:read:call_recording`, `phone:read:call_recording:admin` |
| [Download a phone recording](/docs/api/rest/reference/phone/ma/#operation/phoneDownloadRecordingFile) | `phone:read:call_recording:master` |
| [Get call recordings](/docs/api/rest/reference/phone/methods/#operation/getPhoneRecordings) | `phone:read:list_call_recordings:admin` |
| [Get call recordings](/docs/api/rest/reference/phone/ma/#operation/getPhoneRecordings) | `phone:read:list_call_recordings:master` |
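
Each recording endpoint appears twice: once under `/methods/` with the unsuffixed or `:admin` scopes, and once under `/ma/` with the `:master` scope. A minimal sketch that parses one such row into a record so the table can be queried instead of retyped, assuming rows keep the format used here. `ScopeRow` and `parse_row` are hypothetical names.

```python
import re
from dataclasses import dataclass

# Assumption: rows look like "| [name](url) | scopes |", with each scope in backticks.
ROW = re.compile(r"\[(?P<name>[^\]]+)\]\((?P<url>\S+)\)\s*\|(?P<scopes>.*)\|")


# Hypothetical record type for one table row.
@dataclass(frozen=True)
class ScopeRow:
    name: str
    operation: str
    master: bool
    scopes: tuple[str, ...]


def parse_row(line: str) -> ScopeRow:
    match = ROW.search(line)
    if match is None:
        raise ValueError("not an endpoint row")
    url = match["url"]
    return ScopeRow(
        name=match["name"],
        operation=url.rsplit("/", 1)[-1],  # last URL segment is the operation ID
        master="/ma/" in url,              # /ma/ links pair with :master scopes
        scopes=tuple(re.findall(r"`([^`]+)`", match["scopes"])),
    )


row = parse_row(
    "| [Get user's recordings]"
    "(/docs/api/rest/reference/phone/methods/#operation/phoneUserRecordings) | "
    "`phone:read:list_recordings`, `phone:read:list_recordings:admin` |"
)
print(row.operation, row.master)  # phoneUserRecordings False
```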

### Reports

| API Endpoint | Granular Scopes |
|--------------|-----------------|
| [Get SMS/MMS charges usage report](/docs/api/rest/reference/phone/methods/#operation/GetSMSChargesUsageReport) | `phone:read:sms_charges:admin` |
| [Get SMS/MMS charges usage report](/docs/api/rest/reference/phone/ma/#operation/GetSMSChargesUsageReport) | `phone:read:sms_charges:master` |
| [Get fax charges usage report](/docs/api/rest/reference/phone/methods/#operation/Getfaxchargesusagereport) | `phone:read:fax_charges:admin` |
| [Get fax charges usage report](/docs/api/rest/reference/phone/ma/#operation/Getfaxchargesusagereport) | `phone:read:fax_charges:master` |
| [Get operation logs report](/docs/api/rest/reference/phone/methods/#operation/getPSOperationLogs) | `phone:read:operation_logs:admin` |
| [Get operation logs report](/docs/api/rest/reference/phone/ma/#operation/getPSOperationLogs) | `phone:read:operation_logs:master` |
| [Get call charges usage report](/docs/api/rest/reference/phone/methods/#operation/GetCallChargesUsageReport) | `phone:read:call_charges:admin` |
| [Get call charges usage report](/docs/api/rest/reference/phone/ma/#operation/GetCallChargesUsageReport) | `phone:read:call_charges:master` |

### Routing Rules

| API Endpoint | Granular Scopes |
|--------------|-----------------|
| [Update directory backup routing rule](/docs/api/rest/reference/phone/methods/#operation/updateRoutingRule) | `phone:update:routing_rule:admin` |
| [Update directory backup routing rule](/docs/api/rest/reference/phone/ma/#operation/updateRoutingRule) | `phone:update:routing_rule:master` |
| [List directory backup routing rules](/docs/api/rest/reference/phone/methods/#operation/listRoutingRule) | `phone:read:list_routing_rules:admin` |
| [List directory backup routing rules](/docs/api/rest/reference/phone/ma/#operation/listRoutingRule) | `phone:read:list_routing_rules:master` |
| [Add directory backup routing rule](/docs/api/rest/reference/phone/methods/#operation/addRoutingRule) | `phone:write:routing_rule:admin` |
| [Add directory backup routing rule](/docs/api/rest/reference/phone/ma/#operation/addRoutingRule) | `phone:write:routing_rule:master` |
| [Get directory backup routing rule](/docs/api/rest/reference/phone/methods/#operation/getRoutingRule) | `phone:read:routing_rule:admin` |
| [Get directory backup routing rule](/docs/api/rest/reference/phone/ma/#operation/getRoutingRule) | `phone:read:routing_rule:master` |
| [Delete directory backup routing rule](/docs/api/rest/reference/phone/methods/#operation/deleteRoutingRule) | `phone:delete:routing_rule:admin` |
| [Delete directory backup routing rule](/docs/api/rest/reference/phone/ma/#operation/deleteRoutingRule) | `phone:delete:routing_rule:master` |

### SMS

| API Endpoint | Granular Scopes |
|--------------|-----------------|
| [List user's SMS sessions in descending order](/docs/api/rest/reference/phone/methods/#operation/GetSmsSessions) | `phone:read:sms_session`, `phone:read:sms_session:admin` |
| [List user's SMS sessions in descending order](/docs/api/rest/reference/phone/ma/#operation/GetSmsSessions) | `phone:read:sms_session:master` |
| [Sync SMS by session ID](/docs/api/rest/reference/phone/methods/#operation/smsSessionSync) | `phone:read:sms_session`, `phone:read:sms_session:admin` |
| [Sync SMS by session ID](/docs/api/rest/reference/phone/ma/#operation/smsSessionSync) | `phone:read:sms_session:master` |
| [Get SMS by message ID](/docs/api/rest/reference/phone/methods/#operation/smsByMessageId) | `phone:read:sms_message`, `phone:read:sms_message:admin` |
| [Get SMS by message ID](/docs/api/rest/reference/phone/ma/#operation/smsByMessageId) | `phone:read:sms_message:master` |
| [Get user's SMS sessions](/docs/api/rest/reference/phone/methods/#operation/userSmsSession) | `phone:read:list_sms_sessions`, `phone:read:list_sms_sessions:admin` |
| [Get user's SMS sessions](/docs/api/rest/reference/phone/ma/#operation/userSmsSession) | `phone:read:list_sms_sessions:master` |
| [Get SMS session details](/docs/api/rest/reference/phone/methods/#operation/smsSessionDetails) | `phone:read:sms_session`, `phone:read:sms_session:admin` |
| [Get SMS session details](/docs/api/rest/reference/phone/ma/#operation/smsSessionDetails) | `phone:read:sms_session:master` |
| [Post SMS message](/docs/api/rest/reference/phone/methods/#operation/postSmsMessage) | `phone:read:sms_message`, `phone:read:sms_message:admin` |
| [Get account's SMS sessions](/docs/api/rest/reference/phone/methods/#operation/accountSmsSession) | `phone:read:list_sms_sessions`, `phone:read:list_sms_sessions:admin` |
| [Get account's SMS sessions](/docs/api/rest/reference/phone/ma/#operation/accountSmsSession) | `phone:read:list_sms_sessions:master` |
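
"Post SMS message" is listed under `phone:read:sms_message` scopes and has no `:master` row, so the action segment alone does not show whether a scope set is read-only. A minimal sketch of a check that accounts for this, assuming the row is accurate and that the endpoint sends a message. `SEND_CAPABLE` and `is_read_only` are hypothetical names.

```python
from collections.abc import Iterable

# Assumption: these "read" scopes also authorize the Post SMS message endpoint.
SEND_CAPABLE = {"phone:read:sms_message", "phone:read:sms_message:admin"}


# Hypothetical helper for reviewing a requested scope set.
def is_read_only(scopes: Iterable[str]) -> bool:
    # The second colon-separated segment is the action (read, write, update, delete).
    return all(
        scope.split(":")[1] == "read" and scope not in SEND_CAPABLE
        for scope in scopes
    )


print(is_read_only(["phone:read:sms_session:admin"]))  # True
print(is_read_only(["phone:read:sms_message:admin"]))  # False
```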

### SMS Campaign

| API Endpoint | Granular Scopes |
|--------------|-----------------|
| [Unassign a phone number](/docs/api/rest/reference/phone/methods/#operation/unassignCampaignPhoneNumber) | `phone:delete:sms_campaign_number:admin` |
| [Unassign a phone number](/docs/api/rest/reference/phone/ma/#operation/unassignCampaignPhoneNumber) | `phone:delete:sms_campaign_number:master` |
| [List user's opt statuses of phone numbers](/docs/api/rest/reference/phone/methods/#operation/getUserNumberCampaignOptStatus) | `phone:read:sms_campaign_number_opt_status`, `phone:read:sms_campaign_number_opt_status:admin` |
| [List user's opt statuses of phone numbers](/docs/api/rest/reference/phone/ma/#operation/getUserNumberCampaignOptStatus) | `phone:read:sms_campaign_number_opt_status:master` |
| [List opt statuses of phone numbers assigned to SMS campaign](/docs/api/rest/reference/phone/methods/#operation/getNumberCampaignOptStatus) | `phone:read:sms_campaign_number_opt_status:admin` |
| [List opt statuses of phone numbers assigned to SMS campaign](/docs/api/rest/reference/phone/ma/#operation/getNumberCampaignOptStatus) | `phone:read:sms_campaign_number_opt_status:master` |
| [Assign a phone number to SMS campaign](/docs/api/rest/reference/phone/methods/#operation/assignCampaignPhoneNumbers) | `phone:write:sms_campaign_number:admin` |
| [Assign a phone number to SMS campaign](/docs/api/rest/reference/phone/ma/#operation/assignCampaignPhoneNumbers) | `phone:write:sms_campaign_number:master` |
| [List SMS campaigns](/docs/api/rest/reference/phone/methods/#operation/listAccountSMSCampaigns) | `phone:read:list_sms_campaigns:admin` |
| [List SMS campaigns](/docs/api/rest/reference/phone/ma/#operation/listAccountSMSCampaigns) | `phone:read:list_sms_campaigns:master` |
| [Update opt statuses of phone numbers assigned to SMS campaign](/docs/api/rest/reference/phone/methods/#operation/updateNumberCampaignOptStatus) | `phone:update:sms_campaign_number_opt_status:admin` |
| [Update opt statuses of phone numbers assigned to SMS campaign](/docs/api/rest/reference/phone/ma/#operation/updateNumberCampaignOptStatus) | `phone:update:sms_campaign_number_opt_status:master` |
| [Get an SMS campaign](/docs/api/rest/reference/phone/methods/#operation/GetSMSCampaign) | `phone:read:sms_campaign:admin` |
| [Get an SMS campaign](/docs/api/rest/reference/phone/ma/#operation/GetSMSCampaign) | `phone:read:sms_campaign:master` |

### SMS Consent

| API Endpoint | Granular Scopes |
|--------------|-----------------|
| [List opt statuses of phone numbers assigned to SMS consent](/docs/api/rest/reference/phone/methods/#operation/getNumberConsentOptStatus) | `phone:read:sms_consent_number_opt_status:admin` |
| [List opt statuses of phone numbers assigned to SMS consent](/docs/api/rest/reference/phone/ma/#operation/getNumberConsentOptStatus) | `phone:read:sms_consent_number_opt_status:master` |

### Setting Templates

| API Endpoint | Granular Scopes |
|--------------|-----------------|
| [Add a setting template](/docs/api/rest/reference/phone/methods/#operation/addSettingTemplate) | `phone:write:setting_template:admin` |
| [Add a setting template](/docs/api/rest/reference/phone/ma/#operation/addSettingTemplate) | `phone:write:setting_template:master` |
| [Get setting template details](/docs/api/rest/reference/phone/methods/#operation/getSettingTemplate) | `phone:read:setting_template:admin` |
| [Get setting template details](/docs/api/rest/reference/phone/ma/#operation/getSettingTemplate) | `phone:read:setting_template:master` |
| [Update a setting template](/docs/api/rest/reference/phone/methods/#operation/updateSettingTemplate) | `phone:update:setting_template:admin` |
| [Update a setting template](/docs/api/rest/reference/phone/ma/#operation/updateSettingTemplate) | `phone:update:setting_template:master` |
| [List setting templates](/docs/api/rest/reference/phone/methods/#operation/listSettingTemplates) | `phone:read:list_setting_templates:admin` |
| [List setting templates](/docs/api/rest/reference/phone/ma/#operation/listSettingTemplates) | `phone:read:list_setting_templates:master` |
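
The scopes in these tables follow the `<service>:<action>:<data_claim>:<access>` format, where `access` is empty (user), `admin`, or `master`. The following is a minimal sketch of splitting a scope into those parts. The `parse_scope` helper is a hypothetical name, not a Zoom API.

```python
from typing import NamedTuple, Optional


class Scope(NamedTuple):
    # Field names follow the granular scope format.
    service: str
    action: str
    data_claim: str
    access: Optional[str]  # "admin", "master", or None when there is no suffix


def parse_scope(scope: str) -> Scope:
    """Hypothetical helper: split a granular scope on ':'."""
    parts = scope.split(":")
    if len(parts) == 3:
        return Scope(*parts, None)
    # access is empty (user), "admin", or "master".
    if len(parts) == 4 and parts[3] in ("admin", "master"):
        return Scope(*parts)
    raise ValueError(f"unexpected scope format: {scope!r}")


parsed = parse_scope("phone:update:setting_template:admin")
print(parsed.action, parsed.data_claim, parsed.access)
# → update setting_template admin
```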

### Settings

| API Endpoint | Granular Scopes |
|--------------|-----------------|
| [List ported numbers](/docs/api/rest/reference/phone/methods/#operation/listPortedNumbers) | `phone:read:list_ported_numbers:admin` |
| [List ported numbers](/docs/api/rest/reference/phone/ma/#operation/listPortedNumbers) | `phone:read:list_ported_numbers:master` |
| [Update account policy](/docs/api/rest/reference/phone/methods/#operation/updateAccountPolicy) | `phone:update:policy:admin` |
| [Update account policy](/docs/api/rest/reference/phone/ma/#operation/updateAccountPolicy) | `phone:update:policy:master` |
| [List SIP groups](/docs/api/rest/reference/phone/methods/#operation/listSipGroups) | `phone:read:list_sip_groups:admin` |
| [List SIP groups](/docs/api/rest/reference/phone/ma/#operation/listSipGroups) | `phone:read:list_sip_groups:master` |
| [Get ported numbers details](/docs/api/rest/reference/phone/methods/#operation/getPortedNumbersDetails) | `phone:read:ported_number:admin` |
| [Get ported numbers details](/docs/api/rest/reference/phone/ma/#operation/getPortedNumbersDetails) | `phone:read:ported_number:master` |
| [List BYOC SIP trunks](/docs/api/rest/reference/phone/methods/#operation/listBYOCSIPTrunk) | `phone:read:list_sip_trunks:admin` |
| [List BYOC SIP trunks](/docs/api/rest/reference/phone/ma/#operation/listBYOCSIPTrunk) | `phone:read:list_sip_trunks:master` |
| [Update phone account settings](/docs/api/rest/reference/phone/methods/#operation/updatePhoneSettings) | `phone:update:settings:admin` |
| [Update phone account settings](/docs/api/rest/reference/phone/ma/#operation/updatePhoneSettings) | `phone:update:settings:master` |
| [Get account policy details](/docs/api/rest/reference/phone/methods/#operation/GetAccountPolicyDetails) | `phone:read:policy:admin` |
| [Get account policy details](/docs/api/rest/reference/phone/ma/#operation/GetAccountPolicyDetails) | `phone:read:policy:master` |
| [Get phone account settings](/docs/api/rest/reference/phone/methods/#operation/phoneSetting) | `phone:read:settings:admin` |
| [Get phone account settings](/docs/api/rest/reference/phone/ma/#operation/phoneSetting) | `phone:read:settings:master` |
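
Reading and changing account settings use separate scopes, so a read-only app can be checked for scopes it should not request. This is a rough sketch that assumes any action other than `read` can modify data. The `mutating_scopes` helper and the sample scope list are hypothetical.

```python
def mutating_scopes(scopes: list[str]) -> list[str]:
    """Hypothetical helper: return scopes whose action segment is not 'read'."""
    # Assumption: the second ':'-separated segment is the action.
    return sorted(s for s in scopes if s.split(":")[1] != "read")


# Illustrative scope list for a reporting app that should only read settings.
requested = [
    "phone:read:settings:admin",
    "phone:read:policy:admin",
    "phone:update:policy:admin",
    "phone:read:list_sip_trunks:admin",
]

print(mutating_scopes(requested))
# → ['phone:update:policy:admin']
```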

### Shared Line Appearance

| API Endpoint | Granular Scopes |
|--------------|-----------------|
| [List shared line appearances](/docs/api/rest/reference/phone/methods/#operation/listSharedLineAppearances) | `phone:read:list_shared_line_appearances:admin` |
| [List shared line appearances](/docs/api/rest/reference/phone/ma/#operation/listSharedLineAppearances) | `phone:read:list_shared_line_appearances:master` |

### Shared Line Group

| API Endpoint | Granular Scopes |
|--------------|-----------------|
| [Unassign a member from a shared line group](/docs/api/rest/reference/phone/methods/#operation/deleteAMemberSLG) | `phone:delete:shared_line_member:admin` |
| [Unassign a member from a shared line group](/docs/api/rest/reference/phone/ma/#operation/deleteAMemberSLG) | `phone:delete:shared_line_member:master` |
| [Assign phone numbers](/docs/api/rest/reference/phone/methods/#operation/assignPhoneNumbersSLG) | `phone:write:shared_line_group_number:admin` |
| [Assign phone numbers](/docs/api/rest/reference/phone/ma/#operation/assignPhoneNumbersSLG) | `phone:write:shared_line_group_number:master` |
| [Unassign members from a shared line group](/docs/api/rest/reference/phone/methods/#operation/deleteMembersOfSLG) | `phone:delete:shared_line_member:admin` |
| [Unassign members from a shared line group](/docs/api/rest/reference/phone/ma/#operation/deleteMembersOfSLG) | `phone:delete:shared_line_member:master` |
| [Unassign all phone numbers](/docs/api/rest/reference/phone/methods/#operation/deletePhoneNumbersSLG) | `phone:delete:shared_line_group_number:admin` |
| [Unassign all phone numbers](/docs/api/rest/reference/phone/ma/#operation/deletePhoneNumbersSLG) | `phone:delete:shared_line_group_number:master` |
| [Add a policy setting to a shared line group](/docs/api/rest/reference/phone/methods/#operation/addSLGPolicySubSetting) | `phone:write:shared_line_group_policy:admin` |
| [Add a policy setting to a shared line group](/docs/api/rest/reference/phone/ma/#operation/addSLGPolicySubSetting) | `phone:write:shared_line_group_policy:master` |
| [Add members to a shared line group](/docs/api/rest/reference/phone/methods/#operation/addMembersToSharedLineGroup) | `phone:write:shared_line_member:admin` |
| [Add members to a shared line group](/docs/api/rest/reference/phone/ma/#operation/addMembersToSharedLineGroup) | `phone:write:shared_line_member:master` |
| [Update a shared line group policy](/docs/api/rest/reference/phone/methods/#operation/updateSharedLineGroupPolicy) | `phone:update:shared_line_group_policy:admin` |
| [Update a shared line group policy](/docs/api/rest/reference/phone/ma/#operation/updateSharedLineGroupPolicy) | `phone:update:shared_line_group_policy:master` |
| [Update an SLG policy setting](/docs/api/rest/reference/phone/methods/#operation/updateSLGPolicySubSetting) | `phone:update:shared_line_group_policy:admin` |
| [Update an SLG policy setting](/docs/api/rest/reference/phone/ma/#operation/updateSLGPolicySubSetting) | `phone:update:shared_line_group_policy:master` |
| [Update a shared line group](/docs/api/rest/reference/phone/methods/#operation/updateASharedLineGroup) | `phone:update:shared_line_group:admin` |
| [Update a shared line group](/docs/api/rest/reference/phone/ma/#operation/updateASharedLineGroup) | `phone:update:shared_line_group:master` |
| [Unassign a phone number](/docs/api/rest/reference/phone/methods/#operation/deleteAPhoneNumberSLG) | `phone:delete:shared_line_group_number:admin` |
| [Unassign a phone number](/docs/api/rest/reference/phone/ma/#operation/deleteAPhoneNumberSLG) | `phone:delete:shared_line_group_number:master` |
| [Get a shared line group policy](/docs/api/rest/reference/phone/methods/#operation/getSharedLineGroupPolicy) | `phone:read:shared_line_group_policy:admin` |
| [Get a shared line group policy](/docs/api/rest/reference/phone/ma/#operation/getSharedLineGroupPolicy) | `phone:read:shared_line_group_policy:master` |
| [Get a shared line group](/docs/api/rest/reference/phone/methods/#operation/getASharedLineGroup) | `phone:read:shared_line_group:admin` |
| [Get a shared line group](/docs/api/rest/reference/phone/ma/#operation/getASharedLineGroup) | `phone:read:shared_line_group:master` |
| [List shared line groups](/docs/api/rest/reference/phone/methods/#operation/listSharedLineGroups) | `phone:read:list_shared_line_groups:admin` |
| [List shared line groups](/docs/api/rest/reference/phone/ma/#operation/listSharedLineGroups) | `phone:read:list_shared_line_groups:master` |
| [Delete a shared line group](/docs/api/rest/reference/phone/methods/#operation/deleteASharedLineGroup) | `phone:delete:shared_line_group:admin` |
| [Delete a shared line group](/docs/api/rest/reference/phone/ma/#operation/deleteASharedLineGroup) | `phone:delete:shared_line_group:master` |
| [Delete an SLG policy setting](/docs/api/rest/reference/phone/methods/#operation/removeSLGPolicySubSetting) | `phone:delete:shared_line_group_policy:admin` |
| [Delete an SLG policy setting](/docs/api/rest/reference/phone/ma/#operation/removeSLGPolicySubSetting) | `phone:delete:shared_line_group_policy:master` |
| [Create a shared line group](/docs/api/rest/reference/phone/methods/#operation/createASharedLineGroup) | `phone:write:shared_line_group:admin` |
| [Create a shared line group](/docs/api/rest/reference/phone/ma/#operation/createASharedLineGroup) | `phone:write:shared_line_group:master` |
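
Several endpoints in this table share one scope, so an app may need fewer scopes than it has calls. The following sketch collapses a list of operations into the distinct scopes they need. The operation IDs and scopes come from the table; the `required_scopes` helper is hypothetical.

```python
# Operation ID -> scope without its level suffix (subset of the table).
SLG_SCOPES = {
    "deleteAMemberSLG": "phone:delete:shared_line_member",
    "deleteMembersOfSLG": "phone:delete:shared_line_member",
    "updateSharedLineGroupPolicy": "phone:update:shared_line_group_policy",
    "updateSLGPolicySubSetting": "phone:update:shared_line_group_policy",
}


def required_scopes(operations: list[str], level: str) -> list[str]:
    """Hypothetical helper: distinct scopes for the given operations."""
    # This table lists only the admin and master variants.
    if level not in ("admin", "master"):
        raise ValueError("level must be 'admin' or 'master'")
    return sorted({f"{SLG_SCOPES[op]}:{level}" for op in operations})


# Four operations collapse to two scopes.
scopes = required_scopes(list(SLG_SCOPES), "admin")
print(scopes)
```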

### Sites

| API Endpoint | Granular Scopes |
|--------------|-----------------|
| [Get a phone site setting](/docs/api/rest/reference/phone/methods/#operation/getSiteSettingForType) | `phone:read:site_setting:admin` |
| [Get a phone site setting](/docs/api/rest/reference/phone/ma/#operation/getSiteSettingForType) | `phone:read:site_setting:master` |
| [Add a site setting](/docs/api/rest/reference/phone/methods/#operation/addSiteSetting) | `phone:write:site_setting:admin` |
| [Add a site setting](/docs/api/rest/reference/phone/ma/#operation/addSiteSetting) | `phone:write:site_setting:master` |
| [Update a site setting](/docs/api/rest/reference/phone/methods/#operation/updateSiteSetting) | `phone:update:site_setting:admin` |
| [Update a site setting](/docs/api/rest/reference/phone/ma/#operation/updateSiteSetting) | `phone:update:site_setting:master` |
| [Delete a phone site](/docs/api/rest/reference/phone/methods/#operation/deletePhoneSite) | `phone:delete:site:admin` |
| [Delete a phone site](/docs/api/rest/reference/phone/ma/#operation/deletePhoneSite) | `phone:delete:site:master` |
| [Create a phone site](/docs/api/rest/reference/phone/methods/#operation/createPhoneSite) | `phone:write:site:admin` |
| [Create a phone site](/docs/api/rest/reference/phone/ma/#operation/createPhoneSite) | `phone:write:site:master` |
| [Add customized outbound caller ID phone numbers](/docs/api/rest/reference/phone/methods/#operation/addSiteOutboundCallerNumbers) | `phone:write:site_customized_number:admin` |
| [Add customized outbound caller ID phone numbers](/docs/api/rest/reference/phone/ma/#operation/addSiteOutboundCallerNumbers) | `phone:write:site_customized_number:master` |
| [Remove customized outbound caller ID phone numbers](/docs/api/rest/reference/phone/methods/#operation/deleteSiteOutboundCallerNumbers) | `phone:delete:site_customized_number:admin` |
| [Remove customized outbound caller ID phone numbers](/docs/api/rest/reference/phone/ma/#operation/deleteSiteOutboundCallerNumbers) | `phone:delete:site_customized_number:master` |
| [Get phone site details](/docs/api/rest/reference/phone/methods/#operation/getASite) | `phone:read:site:admin` |
| [Get phone site details](/docs/api/rest/reference/phone/ma/#operation/getASite) | `phone:read:site:master` |
| [Delete a site setting](/docs/api/rest/reference/phone/methods/#operation/deleteSiteSetting) | `phone:delete:site_setting:admin` |
| [Delete a site setting](/docs/api/rest/reference/phone/ma/#operation/deleteSiteSetting) | `phone:delete:site_setting:master` |
| [Update phone site details](/docs/api/rest/reference/phone/methods/#operation/updateSiteDetails) | `phone:update:site:admin` |
| [Update phone site details](/docs/api/rest/reference/phone/ma/#operation/updateSiteDetails) | `phone:update:site:master` |
| [List customized outbound caller ID phone numbers](/docs/api/rest/reference/phone/methods/#operation/listSiteCustomizeOutboundCallerNumbers) | `phone:read:list_site_customized_number:admin` |
| [List customized outbound caller ID phone numbers](/docs/api/rest/reference/phone/ma/#operation/listSiteCustomizeOutboundCallerNumbers) | `phone:read:list_site_customized_number:master` |
| [List phone sites](/docs/api/rest/reference/phone/methods/#operation/listPhoneSites) | `phone:read:list_sites:admin` |
| [List phone sites](/docs/api/rest/reference/phone/ma/#operation/listPhoneSites) | `phone:read:list_sites:master` |
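
Listing sites and fetching one site's details are separate scopes, so a list-then-fetch flow likely needs both. This sketch reports which scopes a token lacks, assuming the token's `scope` value is space-delimited (as in RFC 6749) and that one scope does not imply another. The `missing_scopes` helper is hypothetical.

```python
# Operation ID -> admin scope (subset of the table).
SITE_SCOPES = {
    "listPhoneSites": "phone:read:list_sites:admin",
    "getASite": "phone:read:site:admin",
}


def missing_scopes(granted: str, operations: list[str]) -> list[str]:
    """Hypothetical helper: scopes the operations need but the token lacks."""
    # Assumption: granted scopes are space-delimited and matched exactly.
    have = set(granted.split())
    return sorted({SITE_SCOPES[op] for op in operations} - have)


missing = missing_scopes("phone:read:list_sites:admin", ["listPhoneSites", "getASite"])
print(missing)
# → ['phone:read:site:admin']
```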

### Users

| API Endpoint | Granular Scopes |
|--------------|-----------------|
| [Unassign a user's calling plan](/docs/api/rest/reference/phone/methods/#operation/unassignCallingPlan) | `phone:delete:users_calling_plan`, `phone:delete:users_calling_plan:admin` |
| [Unassign a user's calling plan](/docs/api/rest/reference/phone/ma/#operation/unassignCallingPlan) | `phone:delete:users_calling_plan:master` |
| [Get a user's profile](/docs/api/rest/reference/phone/methods/#operation/phoneUser) | `phone:read:user`, `phone:read:user:admin` |
| [Get a user's profile](/docs/api/rest/reference/phone/ma/#operation/phoneUser) | `phone:read:user:master` |
| [List phone users](/docs/api/rest/reference/phone/methods/#operation/listPhoneUsers) | `phone:read:list_users:admin` |
| [List phone users](/docs/api/rest/reference/phone/ma/#operation/listPhoneUsers) | `phone:read:list_users:master` |
| [Update a user's calling plan](/docs/api/rest/reference/phone/methods/#operation/updateCallingPlan) | `phone:update:calling_plan`, `phone:update:calling_plan:admin` |
| [Update a user's calling plan](/docs/api/rest/reference/phone/ma/#operation/updateCallingPlan) | `phone:update:calling_plan:master` |
| [Update multiple users' properties in batch](/docs/api/rest/reference/phone/methods/#operation/updateUsersPropertiesInBatch) | `phone:update:batch_users:admin` |
| [Update multiple users' properties in batch](/docs/api/rest/reference/phone/ma/#operation/updateUsersPropertiesInBatch) | `phone:update:batch_users:master` |
| [Assign a calling plan to a user](/docs/api/rest/reference/phone/methods/#operation/assignCallingPlan) | `phone:write:calling_plan`, `phone:write:calling_plan:admin` |
| [Assign a calling plan to a user](/docs/api/rest/reference/phone/ma/#operation/assignCallingPlan) | `phone:write:calling_plan:master` |
| [Get user policy details](/docs/api/rest/reference/phone/methods/#operation/GetUserPolicyDetails) | `phone:read:user_policy:admin` |
| [Get user policy details](/docs/api/rest/reference/phone/ma/#operation/GetUserPolicyDetails) | `phone:read:user_policy:master` |
| [List users' phone numbers for a customized outbound caller ID](/docs/api/rest/reference/phone/methods/#operation/listUserCustomizeOutboundCallerNumbers) | `phone:read:list_user_customized_number`, `phone:read:list_user_customized_number:admin` |
| [List users' phone numbers for a customized outbound caller ID](/docs/api/rest/reference/phone/ma/#operation/listUserCustomizeOutboundCallerNumbers) | `phone:read:list_user_customized_number:master` |
| [Get a user's profile settings](/docs/api/rest/reference/phone/methods/#operation/phoneUserSettings) | `phone:read:user_setting`, `phone:read:user_setting:admin` |
| [Get a user's profile settings](/docs/api/rest/reference/phone/ma/#operation/phoneUserSettings) | `phone:read:user_setting:master` |
| [Update user policy](/docs/api/rest/reference/phone/methods/#operation/updateUserPolicy) | `phone:update:user_policy:admin` |
| [Update user policy](/docs/api/rest/reference/phone/ma/#operation/updateUserPolicy) | `phone:update:user_policy:master` |
| [Remove users' customized outbound caller ID phone numbers](/docs/api/rest/reference/phone/methods/#operation/deleteUserOutboundCallerNumbers) | `phone:delete:user_customized_number`, `phone:delete:user_customized_number:admin` |
| [Remove users' customized outbound caller ID phone numbers](/docs/api/rest/reference/phone/ma/#operation/deleteUserOutboundCallerNumbers) | `phone:delete:user_customized_number:master` |
| [Update a user's profile settings](/docs/api/rest/reference/phone/methods/#operation/updateUserSettings) | `phone:update:user_setting`, `phone:update:user_setting:admin` |
| [Update a user's profile settings](/docs/api/rest/reference/phone/ma/#operation/updateUserSettings) | `phone:update:user_setting:master` |
| [Add a user's shared access setting](/docs/api/rest/reference/phone/methods/#operation/addUserSetting) | `phone:write:shared_setting`, `phone:write:shared_setting:admin` |
| [Add a user's shared access setting](/docs/api/rest/reference/phone/ma/#operation/addUserSetting) | `phone:write:shared_setting:master` |
| [Batch add users](/docs/api/rest/reference/phone/methods/#operation/batchAddUsers) | `phone:write:batch_users:admin` |
| [Batch add users](/docs/api/rest/reference/phone/ma/#operation/batchAddUsers) | `phone:write:batch_users:master` |
| [Update a user's shared access setting](/docs/api/rest/reference/phone/methods/#operation/updateUserSetting) | `phone:update:shared_setting`, `phone:update:shared_setting:admin` |
| [Update a user's shared access setting](/docs/api/rest/reference/phone/ma/#operation/updateUserSetting) | `phone:update:shared_setting:master` |
| [Delete a user's shared access setting](/docs/api/rest/reference/phone/methods/#operation/deleteUserSetting) | `phone:delete:shared_setting`, `phone:delete:shared_setting:admin` |
| [Delete a user's shared access setting](/docs/api/rest/reference/phone/ma/#operation/deleteUserSetting) | `phone:delete:shared_setting:master` |
| [Update a user's profile](/docs/api/rest/reference/phone/methods/#operation/updateUserProfile) | `phone:update:user`, `phone:update:user:admin` |
| [Update a user's profile](/docs/api/rest/reference/phone/ma/#operation/updateUserProfile) | `phone:update:user:master` |
| [Add phone numbers for users' customized outbound caller ID](/docs/api/rest/reference/phone/methods/#operation/addUserOutboundCallerNumbers) | `phone:write:user_customized_number`, `phone:write:user_customized_number:admin` |
| [Add phone numbers for users' customized outbound caller ID](/docs/api/rest/reference/phone/ma/#operation/addUserOutboundCallerNumbers) | `phone:write:user_customized_number:master` |
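
Some endpoints here list an unsuffixed scope alongside `:admin` and `:master`, while others (such as listing phone users) do not. The following sketch picks the narrowest listed scope for an operation, assuming the unsuffixed form is narrowest, then `:admin`, then `:master`. The `breadth` and `narrowest_scope` helpers are hypothetical.

```python
# Operation ID -> every scope the table lists for it (subset of the table).
USER_SCOPES = {
    "phoneUser": [
        "phone:read:user:master",
        "phone:read:user:admin",
        "phone:read:user",
    ],
    "listPhoneUsers": [
        "phone:read:list_users:master",
        "phone:read:list_users:admin",
    ],
}


def breadth(scope: str) -> int:
    """Hypothetical ranking. Assumption: unsuffixed < admin < master."""
    suffix = scope.rsplit(":", 1)[1]
    return {"admin": 1, "master": 2}.get(suffix, 0)


def narrowest_scope(operation: str) -> str:
    """Hypothetical helper: the lowest-ranked scope listed for an operation."""
    return min(USER_SCOPES[operation], key=breadth)


print(narrowest_scope("phoneUser"))       # → phone:read:user
print(narrowest_scope("listPhoneUsers"))  # → phone:read:list_users:admin
```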

### Voicemails

| API Endpoint | Granular Scopes |
|--------------|-----------------|
| [Get a user's voicemails](/docs/api/rest/reference/phone/methods/#operation/phoneUserVoiceMails) | `phone:read:list_voicemails`, `phone:read:list_voicemails:admin` |
| [Get a user's voicemails](/docs/api/rest/reference/phone/ma/#operation/phoneUserVoiceMails) | `phone:read:list_voicemails:master` |
| [Update voicemail read status](/docs/api/rest/reference/phone/methods/#operation/updateVoicemailReadStatus) | `phone:update:voicemail`, `phone:update:voicemail:admin` |
| [Update voicemail read status](/docs/api/rest/reference/phone/ma/#operation/updateVoicemailReadStatus) | `phone:update:voicemail:master` |
| [Get account voicemails](/docs/api/rest/reference/phone/methods/#operation/accountVoiceMails) | `phone:read:list_voicemails:admin` |
| [Get account voicemails](/docs/api/rest/reference/phone/ma/#operation/accountVoiceMails) | `phone:read:list_voicemails:master` |
| [Get user voicemail details from a call log](/docs/api/rest/reference/phone/methods/#operation/getVoicemailDetailsByCallIdOrCallLogId) | `phone:read:voicemail`, `phone:read:voicemail:admin` |
| [Get user voicemail details from a call log](/docs/api/rest/reference/phone/ma/#operation/getVoicemailDetailsByCallIdOrCallLogId) | `phone:read:voicemail:master` |
| [Get voicemail details](/docs/api/rest/reference/phone/methods/#operation/getVoicemailDetails) | `phone:read:voicemail`, `phone:read:voicemail:admin` |
| [Get voicemail details](/docs/api/rest/reference/phone/ma/#operation/getVoicemailDetails) | `phone:read:voicemail:master` |
| [Download a phone voicemail](/docs/api/rest/reference/phone/methods/#operation/phoneDownloadVoicemailFile) | `phone:read:voicemail`, `phone:read:voicemail:admin` |
| [Download a phone voicemail](/docs/api/rest/reference/phone/ma/#operation/phoneDownloadVoicemailFile) | `phone:read:voicemail:master` |
| [Delete a voicemail](/docs/api/rest/reference/phone/methods/#operation/deleteVoicemail) | `phone:delete:voicemail`, `phone:delete:voicemail:admin` |
| [Delete a voicemail](/docs/api/rest/reference/phone/ma/#operation/deleteVoicemail) | `phone:delete:voicemail:master` |
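
The unsuffixed `phone:read:list_voicemails` scope is listed for a user's voicemails but not for account voicemails. The following is a minimal pre-flight check, assuming that scopes listed together in one cell are alternatives (any one is enough) and that the granted scopes arrive as a space-delimited string. The `can_call` helper is hypothetical.

```python
# Operation ID -> scopes listed on its non-master row.
VOICEMAIL_SCOPES = {
    "phoneUserVoiceMails": {
        "phone:read:list_voicemails",
        "phone:read:list_voicemails:admin",
    },
    "accountVoiceMails": {"phone:read:list_voicemails:admin"},
}


def can_call(operation: str, granted: str) -> bool:
    """Hypothetical helper: True if any listed scope was granted."""
    # Assumption: scopes in one table cell are alternatives, not all required.
    return bool(VOICEMAIL_SCOPES[operation] & set(granted.split()))


token_scope = "phone:read:list_voicemails phone:read:voicemail"
print(can_call("phoneUserVoiceMails", token_scope))  # → True
print(can_call("accountVoiceMails", token_scope))    # → False
```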

### Zoom Rooms

| API Endpoint | Granular Scopes |
|--------------|-----------------|
| [Remove a phone number from a Zoom Room](/docs/api/rest/reference/phone/methods/#operation/UnassignPhoneNumberFromZoomRoom) | `phone:delete:room_phone_number:admin` |
| [Remove a phone number from a Zoom Room](/docs/api/rest/reference/phone/ma/#operation/UnassignPhoneNumberFromZoomRoom) | `phone:delete:room_phone_number:master` |
| [Assign calling plans to a Zoom Room](/docs/api/rest/reference/phone/methods/#operation/assignCallingPlanToRoom) | `phone:write:room_calling_plan:admin` |
| [Assign calling plans to a Zoom Room](/docs/api/rest/reference/phone/ma/#operation/assignCallingPlanToRoom) | `phone:write:room_calling_plan:master` |
| [Add a Zoom Room to Zoom Phone](/docs/api/rest/reference/phone/methods/#operation/addZoomRoom) | `phone:write:room:admin` |
| [Add a Zoom Room to Zoom Phone](/docs/api/rest/reference/phone/ma/#operation/addZoomRoom) | `phone:write:room:master` |
| [Update a Zoom Room under Zoom Phone license](/docs/api/rest/reference/phone/methods/#operation/updateZoomRoom) | `phone:update:room:admin` |
| [Update a Zoom Room under Zoom Phone license](/docs/api/rest/reference/phone/ma/#operation/updateZoomRoom) | `phone:update:room:master` |
| [Assign phone numbers to a Zoom Room](/docs/api/rest/reference/phone/methods/#operation/assignPhoneNumberToZoomRoom) | `phone:write:room_phone_number:admin` |
| [Assign phone numbers to a Zoom Room](/docs/api/rest/reference/phone/ma/#operation/assignPhoneNumberToZoomRoom) | `phone:write:room_phone_number:master` |
| [Remove a calling plan from a Zoom Room](/docs/api/rest/reference/phone/methods/#operation/unassignCallingPlanFromRoom) | `phone:delete:room_calling_plan:admin` |
| [Remove a calling plan from a Zoom Room](/docs/api/rest/reference/phone/ma/#operation/unassignCallingPlanFromRoom) | `phone:delete:room_calling_plan:master` |
| [List Zoom Rooms without Zoom Phone assignment](/docs/api/rest/reference/phone/methods/#operation/listUnassignedZoomRooms) | `phone:read:list_rooms:admin` |
| [List Zoom Rooms without Zoom Phone assignment](/docs/api/rest/reference/phone/ma/#operation/listUnassignedZoomRooms) | `phone:read:list_rooms:master` |
| [Remove a Zoom Room from a Zoom Phone account](/docs/api/rest/reference/phone/methods/#operation/RemoveZoomRoom) | `phone:delete:room:admin` |
| [Remove a Zoom Room from a Zoom Phone account](/docs/api/rest/reference/phone/ma/#operation/RemoveZoomRoom) | `phone:delete:room:master` |
| [Get a Zoom Room under Zoom Phone license](/docs/api/rest/reference/phone/methods/#operation/getZoomRoom) | `phone:read:room:admin` |
| [Get a Zoom Room under Zoom Phone license](/docs/api/rest/reference/phone/ma/#operation/getZoomRoom) | `phone:read:room:master` |
| [List Zoom Rooms under Zoom Phone license](/docs/api/rest/reference/phone/methods/#operation/listZoomRooms) | `phone:read:list_rooms:admin` |
| [List Zoom Rooms under Zoom Phone license](/docs/api/rest/reference/phone/ma/#operation/listZoomRooms) | `phone:read:list_rooms:master` |
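
To see which endpoints a scope unlocks, the table can be inverted into a scope-to-operations index. This sketch assumes each row has an `#operation/<id>` link and backtick-quoted scopes. The `index_by_scope` helper is hypothetical, and the sample rows use shortened link text and paths.

```python
import re
from collections import defaultdict

# Shortened versions of three rows from the table.
ROWS = [
    "| [List unassigned](#operation/listUnassignedZoomRooms) | `phone:read:list_rooms:admin` |",
    "| [List](#operation/listZoomRooms) | `phone:read:list_rooms:admin` |",
    "| [Get](#operation/getZoomRoom) | `phone:read:room:admin` |",
]


def index_by_scope(rows: list[str]) -> dict[str, list[str]]:
    """Hypothetical helper: map each scope to the operations that list it."""
    index = defaultdict(list)
    for row in rows:
        match = re.search(r"#operation/([^)]+)\)", row)
        if match is None:
            continue  # header and separator rows have no operation link
        for scope in re.findall(r"`([^`]+)`", row):
            index[scope].append(match.group(1))
    return dict(index)


index = index_by_scope(ROWS)
print(index["phone:read:list_rooms:admin"])
# → ['listUnassignedZoomRooms', 'listZoomRooms']
```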

## Zoom Revenue Accelerator


### Accounts

| API Endpoint | Granular Scopes |
|--------------|-----------------|
| [Get indicator settings [Deprecated]](/docs/api/rest/reference/iq/methods/#operation/accountSettingsIndicatorsDeprecated) | `zra:read:indicator`, `zra:read:indicator:admin` |
| [Get indicator settings](/docs/api/rest/reference/iq/methods/#operation/accountIndicatorsSettings) | `zra:read:indicator`, `zra:read:indicator:admin` |

### Conversations

| API Endpoint | Granular Scopes |
|--------------|-----------------|
| [Upload IQ multipart file](/docs/api/rest/reference/iq/methods/#operation/UploadZraMultipartFile.) | `zra:write:file`, `zra:write:file:admin` |
| [Get conversation comments [Deprecated]](/docs/api/rest/reference/iq/methods/#operation/getConversationCommentsDeprecated) | `zra:read:list_conversation_comments`, `zra:read:list_conversation_comments:admin` |
| [Delete conversation comment [Deprecated]](/docs/api/rest/reference/iq/methods/#operation/deleteConversationCommentDeprecated) | `zra:delete:conversation_comment`, `zra:delete:conversation_comment:admin` |
| [Add new comments to the conversation [Deprecated]](/docs/api/rest/reference/iq/methods/#operation/addConversationCommentDeprecated) | `zra:write:conversation_comment`, `zra:write:conversation_comment:admin` |
| [Add new comments to the conversation](/docs/api/rest/reference/iq/methods/#operation/addConversationComments) | `zra:read:list_conversation_comments`, `zra:read:list_conversation_comments:admin` |
| [Get conversation content analysis [Deprecated]](/docs/api/rest/reference/iq/methods/#operation/getConversationContentAnalysisDeprecated) | `zra:read:conversation_analysis`, `zra:read:conversation_analysis:admin` |
| [Get a user's playlist [Deprecated]](/docs/api/rest/reference/iq/methods/#operation/getUserPlaylistDeprecated) | `zra:read:list_conversation_playlists` |
| [Get conversation comments](/docs/api/rest/reference/iq/methods/#operation/getConversationCommentsById) | `zra:read:list_conversation_comments`, `zra:read:list_conversation_comments:admin` |
| [List conversations [Deprecated]](/docs/api/rest/reference/iq/methods/#operation/listConversationsDeprecated) | `zra:read:list_conversations`, `zra:read:list_conversations:admin` |
| [Update conversation host id to new host id by conversation id [Deprecated]](/docs/api/rest/reference/iq/methods/#operation/UpdateconversationhostidtonewhostidbyconversationidDeprecated) | `zra:update:conversation_host`, `zra:update:conversation_host:admin` |
| [Delete conversation by conversation ID [Deprecated]](/docs/api/rest/reference/iq/methods/#operation/deleteConversationDeprecated) | `zra:delete:conversations`, `zra:delete:conversations:admin` |
| [Get conversation content analysis](/docs/api/rest/reference/iq/methods/#operation/getConversationContentAnalysisById) | `zra:read:conversation_analysis`, `zra:read:conversation_analysis:admin` |
| [Update conversation host id to new host id by conversation id](/docs/api/rest/reference/iq/methods/#operation/UpdateConversationhostid2NewHostidByConversationId) | `zra:update:conversation_host`, `zra:update:conversation_host:admin` |
| [Add conversation by file id or download url.](/docs/api/rest/reference/iq/methods/#operation/AddConversationByFileIdOrDownloadUrl) | `zra:write:conversation`, `zra:write:conversation:admin` |
| [Delete conversation's comment](/docs/api/rest/reference/iq/methods/#operation/deleteConversationCommentById) | `zra:delete:conversation_comment`, `zra:delete:conversation_comment:admin` |
| [Upload iq multipart file. [Deprecated]](/docs/api/rest/reference/iq/methods/#operation/UploadIqMultipartFileDeprecated) | `zra:write:file`, `zra:write:file:admin` |
| [Get conversation information [Deprecated]](/docs/api/rest/reference/iq/methods/#operation/getConversationInfoDeprecated) | `zra:read:conversations:admin`, `zra:read:conversations` |
| [Add conversation by meeting record url or meeting UUID.](/docs/api/rest/reference/iq/methods/#operation/addConversationByRecord) | `zra:write:conversation`, `zra:write:conversation:admin` |
| [Upload IQ file](/docs/api/rest/reference/iq/methods/#operation/UploadZraFile) | `zra:write:file`, `zra:write:file:admin` |
| [Add conversation by file ID or download URL [Deprecated]](/docs/api/rest/reference/iq/methods/#operation/AddConversationByFileIdOrDownloadUrlDeprecated) | `zra:write:conversation`, `zra:write:conversation:admin` |
| [Edit conversation comment [Deprecated]](/docs/api/rest/reference/iq/methods/#operation/editConversationCommentDeprecated) | `zra:update:conversation_comment`, `zra:update:conversation_comment:admin` |
| [Get conversation scorecards [Deprecated]](/docs/api/rest/reference/iq/methods/#operation/getConversationScorecardsDeprecated) | `zra:read:conversation_scorecards`, `zra:read:conversation_scorecards:admin` |
| [Upload IQ file [Deprecated]](/docs/api/rest/reference/iq/methods/#operation/UploadIQFileDeprecated) | `zra:write:file`, `zra:write:file:admin` |
| [Initiate and complete a multipart upload](/docs/api/rest/reference/iq/methods/#operation/InitiateAndCompleteAMultipartUpload) | `zra:write:file`, `zra:write:file:admin` |
| [Get a user's playlist](/docs/api/rest/reference/iq/methods/#operation/getUserPlaylists) | `zra:read:list_conversation_playlists` |
| [List conversations](/docs/api/rest/reference/iq/methods/#operation/listAllConversations) | `zra:read:list_conversations`, `zra:read:list_conversations:admin` |
| [Get conversation interactions](/docs/api/rest/reference/iq/methods/#operation/getConversationInteraction) | `zra:read:conversation_participants`, `zra:read:conversation_participants:admin` |
| [Get conversation information](/docs/api/rest/reference/iq/methods/#operation/getConversationDetail) | `zra:read:conversations`, `zra:read:conversations:admin` |
| [Edit conversation comment](/docs/api/rest/reference/iq/methods/#operation/editConversationCommentById) | `zra:update:conversation_comment`, `zra:update:conversation_comment:admin` |
| [Delete conversation by conversation ID](/docs/api/rest/reference/iq/methods/#operation/deleteConversationById) | `zra:delete:conversations`, `zra:delete:conversations:admin` |
| [Get conversation scorecards](/docs/api/rest/reference/iq/methods/#operation/getConversationScorecardsById) | `zra:read:conversation_scorecards`, `zra:read:conversation_scorecards:admin` |
| [Get conversation interactions [Deprecated]](/docs/api/rest/reference/iq/methods/#operation/getConversationInteractionsDeprecated) | `zra:read:conversation_participants`, `zra:read:conversation_participants:admin` |
| [Add conversation by meeting record url or meeting UUID. [Deprecated]](/docs/api/rest/reference/iq/methods/#operation/addConversationDeprecated) | `zra:write:conversation`, `zra:write:conversation:admin` |
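
When moving off a deprecated endpoint, it can help to confirm that the current one lists the same scopes. The following sketch compares a few pairs, assuming rows with matching titles are the deprecated and current versions of one operation. The `scope_changes` helper is hypothetical.

```python
# Operation ID -> unsuffixed scope listed in the table (subset).
SCOPES = {
    "listConversationsDeprecated": "zra:read:list_conversations",
    "listAllConversations": "zra:read:list_conversations",
    "deleteConversationDeprecated": "zra:delete:conversations",
    "deleteConversationById": "zra:delete:conversations",
    "addConversationCommentDeprecated": "zra:write:conversation_comment",
    "addConversationComments": "zra:read:list_conversation_comments",
}

# Assumption: (deprecated, current) pairs inferred from matching row titles.
PAIRS = [
    ("listConversationsDeprecated", "listAllConversations"),
    ("deleteConversationDeprecated", "deleteConversationById"),
    ("addConversationCommentDeprecated", "addConversationComments"),
]


def scope_changes(pairs: list[tuple[str, str]]) -> list[str]:
    """Hypothetical helper: current operations whose scope differs."""
    return [new for old, new in pairs if SCOPES[old] != SCOPES[new]]


print(scope_changes(PAIRS))
# → ['addConversationComments']
```

The flagged operation adds comments but is listed with a `read` scope, so it may be worth confirming against the endpoint's reference page before relying on it.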

### Deals

| API Endpoint | Granular Scopes |
|--------------|-----------------|
| [List deals](/docs/api/rest/reference/iq/methods/#operation/listAllDeals) | `zra:read:list_deals`, `zra:read:list_deals:admin` |
| [Delete activity from the deal](/docs/api/rest/reference/iq/methods/#operation/DeleteActivityFromDeal) | `zra:delete:deal_activity`, `zra:delete:deal_activity:admin` |
| [Get deal information [Deprecated]](/docs/api/rest/reference/iq/methods/#operation/getDealInfoDeprecated) | `zra:read:deal`, `zra:read:deal:admin` |
| [Get deal activities](/docs/api/rest/reference/iq/methods/#operation/geAllActivitiesFromDeal) | `zra:read:list_deal_activities`, `zra:read:list_deal_activities:admin` |
| [Get deal activities [Deprecated]](/docs/api/rest/reference/iq/methods/#operation/getDealActivitiesDeprecated) | `zra:read:list_deal_activities`, `zra:read:list_deal_activities:admin` |
| [List deals [Deprecated]](/docs/api/rest/reference/iq/methods/#operation/listDealsDeprecated) | `zra:read:list_deals`, `zra:read:list_deals:admin` |
| [Delete activity from the deal [Deprecated]](/docs/api/rest/reference/iq/methods/#operation/DeleteActivityFromTheDealDeprecated) | `zra:delete:deal_activity`, `zra:delete:deal_activity:admin` |
| [Get deal information](/docs/api/rest/reference/iq/methods/#operation/getDealDetail) | `zra:read:deal`, `zra:read:deal:admin` |

### ScheduleMeetings

| API Endpoint | Granular Scopes |
|--------------|-----------------|
| [List scheduled meetings](/docs/api/rest/reference/iq/methods/#operation/Listallscheduledmeetings) | `zra:read:list_conversations`, `zra:read:list_conversations:admin` |

### Teams

| API Endpoint | Granular Scopes |
|--------------|-----------------|
| [Delete team](/docs/api/rest/reference/iq/methods/#operation/DeleteTeam) | `zra:delete:team:admin` |
| [Get team details](/docs/api/rest/reference/iq/methods/#operation/GetTeamDetail) | `zra:read:team:admin` |
| [Assign team managers](/docs/api/rest/reference/iq/methods/#operation/AssignTeamManagers) | `zra:write:team_manages:admin` |
| [Assign team members](/docs/api/rest/reference/iq/methods/#operation/AssignTeamMembers) | `zra:write:team_members:admin` |
| [List unassigned team users](/docs/api/rest/reference/iq/methods/#operation/ListUnassignedTeamUsers) | `zra:read:unassigned_team_users:admin` |
| [Move team to new parent](/docs/api/rest/reference/iq/methods/#operation/MoveTeam) | `zra:update:team:admin` |
| [Remove additional access from current team](/docs/api/rest/reference/iq/methods/#operation/DeleteSharedFromTeams) | `zra:delete:team:admin` |
| [Update team name](/docs/api/rest/reference/iq/methods/#operation/UpdateTeam) | `zra:update:team:admin` |
| [Unassign team members](/docs/api/rest/reference/iq/methods/#operation/UnassignTeamMembers) | `zra:delete:team_members:admin` |
| [List team managers](/docs/api/rest/reference/iq/methods/#operation/ListTeamManagers) | `zra:read:team_managers:admin` |
| [Create team](/docs/api/rest/reference/iq/methods/#operation/CreateTeam) | `zra:write:team:admin` |
| [Grant additional access to current team](/docs/api/rest/reference/iq/methods/#operation/AddSharedFromTeams) | `zra:write:team:admin` |
| [List account teams](/docs/api/rest/reference/iq/methods/#operation/ListTeams) | `zra:read:team_list:admin` |
| [Remove additional access from target teams](/docs/api/rest/reference/iq/methods/#operation/DeleteSharedToTeams) | `zra:delete:team:admin` |
| [Unassign team managers](/docs/api/rest/reference/iq/methods/#operation/UnassignTeamManagers) | `zra:delete:team_managers:admin` |
| [List team members](/docs/api/rest/reference/iq/methods/#operation/ListTeamMembers) | `zra:read:team_members:admin` |
| [Grant additional access to target teams](/docs/api/rest/reference/iq/methods/#operation/AddSharedToTeams) | `zra:write:team:admin` |
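
Several team endpoints share a scope, so an app usually needs fewer scopes than the number of endpoints it calls. A minimal sketch that derives the deduplicated list from a subset of the rows, keyed by the operation IDs in the links; `TEAM_SCOPES` and `scopes_for` are hypothetical names.

```python
# Operation ID -> scope, copied from a subset of the Teams rows.
TEAM_SCOPES = {
    "CreateTeam": "zra:write:team:admin",
    "AddSharedToTeams": "zra:write:team:admin",
    "UpdateTeam": "zra:update:team:admin",
    "MoveTeam": "zra:update:team:admin",
    "ListTeams": "zra:read:team_list:admin",
}


def scopes_for(operations: list[str]) -> list[str]:
    """Hypothetical helper: sorted, deduplicated scopes for the given operations."""
    # The set comprehension collapses operations that share a scope.
    return sorted({TEAM_SCOPES[op] for op in operations})


print(scopes_for(list(TEAM_SCOPES)))
# ['zra:read:team_list:admin', 'zra:update:team:admin', 'zra:write:team:admin']
```

Copy scope strings verbatim when extending the map. Assign Team Managers is listed with `team_manages`, while the read and delete rows use `team_managers`, so confirm that spelling against the Zoom source page.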

## Zoom Rooms


### Room Apps

| API Endpoint | Granular Scopes |
|--------------|-----------------|
| [Configure Zoom Room Controller Apps](/docs/api/rest/reference/zoom-rooms/methods/#operation/ConfigZoomRoomControllerApps) | `zoom_rooms:write:zoom_apps:admin` |

### Visitor Management

| API Endpoint | Granular Scopes |
|--------------|-----------------|
| [Get a list of visitors by location](/docs/api/rest/reference/zoom-rooms/methods/#operation/invitationList) | `visitor_management:read:list_invitations`, `visitor_management:read:list_invitations:admin` |
| [Get invitation details by invitationID](/docs/api/rest/reference/zoom-rooms/methods/#operation/getInvitation) | `visitor_management:read:invitation_details`, `visitor_management:read:invitation_details:admin` |
| [Update an invitation](/docs/api/rest/reference/zoom-rooms/methods/#operation/updateInvitation) | `visitor_management:update:invitation`, `visitor_management:update:invitation:admin` |
| [Send an invitation](/docs/api/rest/reference/zoom-rooms/methods/#operation/createInvitation) | `visitor_management:write:invitation`, `visitor_management:write:invitation:admin` |
| [Check in a visitor](/docs/api/rest/reference/zoom-rooms/methods/#operation/checkinVisitor) | `visitor_management:write:check_in`, `visitor_management:write:check_in:admin` |
| [Delete an invitation](/docs/api/rest/reference/zoom-rooms/methods/#operation/deleteInvitation) | `visitor_management:delete:invitation`, `visitor_management:delete:invitation:admin` |
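
The scopes in these tables follow a `<service>:<action>:<data_claim>:<access>` format, where access is empty (user), `admin`, or `master`. The sketch below splits a scope along that pattern. `parse_scope` is a helper name for illustration, not Zoom terminology.

```python
from typing import NamedTuple


class Scope(NamedTuple):
    # Field names follow the components of the granular scope format.
    service: str
    action: str
    data_claim: str
    access: str


def parse_scope(scope: str) -> Scope:
    """Hypothetical helper: split a granular scope into its segments."""
    parts = scope.split(":")
    if len(parts) == 3:
        parts.append("user")  # No suffix means a user-level scope.
    if len(parts) != 4:
        raise ValueError(f"unexpected scope format: {scope!r}")
    return Scope(*parts)


print(parse_scope("visitor_management:write:check_in").access)        # user
print(parse_scope("visitor_management:write:check_in:admin").access)  # admin
```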

### Workspaces

| API Endpoint | Granular Scopes |
|--------------|-----------------|
| [Get a workspace's reservations](/docs/api/rest/reference/zoom-rooms/methods/#operation/listReservations) | `workspace:read:list_reservations`, `workspace:read:list_reservations:admin` |
| [Get a workspace](/docs/api/rest/reference/zoom-rooms/methods/#operation/getWorkspace) | `workspace:read:list_workspaces`, `workspace:read:list_workspaces:admin` |
| [Add or Update a Workspace floor map](/docs/api/rest/reference/zoom-rooms/methods/#operation/AddOrUpdateAWorkspaceFloorMap) | `workspace:write:location`, `workspace:write:location:admin` |
| [Update a reservation](/docs/api/rest/reference/zoom-rooms/methods/#operation/updateReservation) | `workspace:update:reservation`, `workspace:update:reservation:admin` |
| [Edit a workspace asset](/docs/api/rest/reference/zoom-rooms/methods/#operation/PatchWorkspaceasset) | `workspace:update:asset:admin` |
| [Delete Workspace floor map](/docs/api/rest/reference/zoom-rooms/methods/#operation/DeleteWorkspaceFloorMap) | `workspace:write:location`, `workspace:write:location:admin` |
| [List workspace reservation questionnaires](/docs/api/rest/reference/zoom-rooms/methods/#operation/Listworkspacereservationquestionnaires) | `workspace:read:reservation:admin`, `workspace:read:reservation:master` |
| [Create a reservation](/docs/api/rest/reference/zoom-rooms/methods/#operation/createReservation) | `workspace:write:reservation`, `workspace:write:reservation:admin` |
| [List workspace additional information with time range](/docs/api/rest/reference/zoom-rooms/methods/#operation/Getaworkspaceadditionalenhancements) | `workspace:read:list_workspaces`, `workspace:read:list_workspaces:admin` |
| [Update workspace settings](/docs/api/rest/reference/zoom-rooms/methods/#operation/updateWorkspaceSettings) | `workspace:update:setting:admin`, `workspace:update:setting:master` |
| [Check in/out of a reservation](/docs/api/rest/reference/zoom-rooms/methods/#operation/reservationEvent) | `workspace:write:events`, `workspace:write:events:admin` |
| [Get all workspace assets](/docs/api/rest/reference/zoom-rooms/methods/#operation/Getallworkspaceassets) | `workspace:read:asset:admin` |
| [Create a workspace asset](/docs/api/rest/reference/zoom-rooms/methods/#operation/AddaWorkspaceasset) | `workspace:write:asset:admin` |
| [Get a workspace reservation by reservationId](/docs/api/rest/reference/zoom-rooms/methods/#operation/GETGetaworkspacereservationbyreservationID) | `workspace:read:reservation`, `workspace:read:reservation:admin` |
| [List released workspaces by timeout](/docs/api/rest/reference/zoom-rooms/methods/#operation/getWorksapceReservationReleaseInof) | `zoom_rooms:read:list_release_infos:admin` |
| [Get Workspace Calendar Free/Busy Event](/docs/api/rest/reference/zoom-rooms/methods/#operation/GetWorkspaceCalendarFree/BusyEvent) | `workspace:read:workspace:admin` |
| [List workspaces](/docs/api/rest/reference/zoom-rooms/methods/#operation/listWorkspaces) | `workspace:read:list_workspaces`, `workspace:read:list_workspaces:admin` |
| [Create a workspace](/docs/api/rest/reference/zoom-rooms/methods/#operation/createWorkspace) | `workspace:write:workspace:admin` |
| [Delete a workspace](/docs/api/rest/reference/zoom-rooms/methods/#operation/deleteWorkspace) | `workspace:delete:workspace:admin` |
| [Update a workspace](/docs/api/rest/reference/zoom-rooms/methods/#operation/updateWorkspace) | `workspace:update:workspace:admin` |
| [Get a workspace QR code](/docs/api/rest/reference/zoom-rooms/methods/#operation/getWorkspaceQRCode) | `workspace:read:qr:admin` |
| [Delete a reservation](/docs/api/rest/reference/zoom-rooms/methods/#operation/deleteReservation) | `workspace:delete:reservation`, `workspace:delete:reservation:admin` |
| [Get a location's hot desk usage](/docs/api/rest/reference/zoom-rooms/methods/#operation/getHotDeskUsage) | `workspace:read:usage`, `workspace:read:usage:admin` |
| [Get a user's workspace reservations](/docs/api/rest/reference/zoom-rooms/methods/#operation/userListReservations) | `workspace:read:list_reservations:admin` |
| [Get a workspace asset](/docs/api/rest/reference/zoom-rooms/methods/#operation/get_workspace_asset) | `workspace:read:asset:admin` |
| [Set Workspace Calendar Free/Busy Event](/docs/api/rest/reference/zoom-rooms/methods/#operation/SetCalendarFree/BusyEvent) | `workspace:write:workspace:admin` |
| [Get a workspace location floor map](/docs/api/rest/reference/zoom-rooms/methods/#operation/Getlocationfloormap) | `workspace:read:location`, `workspace:read:location:admin` |
| [Delete a workspace asset](/docs/api/rest/reference/zoom-rooms/methods/#operation/DeleteaWorkspaceasset) | `workspace:delete:asset:admin` |
| [Set a desk assignment](/docs/api/rest/reference/zoom-rooms/methods/#operation/setADeskAssignment) | `workspace:write:assignment:admin` |
| [Get a desk assignment](/docs/api/rest/reference/zoom-rooms/methods/#operation/Getadeskassignment) | `workspace:read:assignment`, `workspace:read:assignment:admin` |
| [Delete a desk assignment](/docs/api/rest/reference/zoom-rooms/methods/#operation/Deleteadeskassignment) | `workspace:delete:assignment:admin` |
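
Workspace rows do not all offer the same levels: some list an unsuffixed and an `:admin` scope, some only `:admin`, and some `:admin` and `:master`. A minimal sketch that picks the variant matching an app's level, assuming an unsuffixed scope is the user-level one; `WORKSPACE_SCOPES` and `pick_scope` are hypothetical names.

```python
from typing import Optional

# Operation ID -> listed scopes, copied from three Workspaces rows.
WORKSPACE_SCOPES = {
    "createReservation": ["workspace:write:reservation", "workspace:write:reservation:admin"],
    "createWorkspace": ["workspace:write:workspace:admin"],
    "updateWorkspaceSettings": ["workspace:update:setting:admin", "workspace:update:setting:master"],
}


def pick_scope(operation: str, level: str) -> Optional[str]:
    """Hypothetical helper: the listed scope for `level`, or None if there is none."""
    for scope in WORKSPACE_SCOPES[operation]:
        parts = scope.split(":")
        # Assumption: a three-segment scope is the user-level variant.
        scope_level = parts[3] if len(parts) == 4 else "user"
        if scope_level == level:
            return scope
    return None


print(pick_scope("createReservation", "user"))  # workspace:write:reservation
print(pick_scope("createWorkspace", "user"))    # None
```

A `None` result means the table lists no scope at that level for the endpoint.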

### Zoom Rooms

| API Endpoint | Granular Scopes |
|--------------|-----------------|
| [Get device information](/docs/api/rest/reference/zoom-rooms/methods/#operation/getRoomDevices) | `zoom_rooms:read:device_profile:admin` |
| [Get Zoom Room settings](/docs/api/rest/reference/zoom-rooms/methods/#operation/getZRSettings) | `zoom_rooms:read:room_settings:admin` |
| [Get Zoom Room settings](/docs/api/rest/reference/zoom-rooms/ma/#operation/getZRSettings) | `zoom_rooms:read:room_settings:master` |
| [List Zoom Rooms](/docs/api/rest/reference/zoom-rooms/methods/#operation/listZoomRooms) | `zoom_rooms:read:list_rooms:admin` |
| [List Zoom Rooms](/docs/api/rest/reference/zoom-rooms/ma/#operation/listZoomRooms) | `zoom_rooms:read:list_rooms:master` |
| [Delete a device profile](/docs/api/rest/reference/zoom-rooms/methods/#operation/deleteRoomProfile) | `zoom_rooms:delete:device_profile:admin` |
| [Delete a device profile](/docs/api/rest/reference/zoom-rooms/ma/#operation/deleteRoomProfile) | `zoom_rooms:delete:device_profile:master` |
| [Use Zoom Room controls](/docs/api/rest/reference/zoom-rooms/methods/#operation/ZoomRoomsControls) | `zoom_rooms:update:room_control:admin` |
| [Use Zoom Room controls](/docs/api/rest/reference/zoom-rooms/ma/#operation/ZoomRoomsControls) | `zoom_rooms:update:room_control:master` |
| [Create a device profile](/docs/api/rest/reference/zoom-rooms/methods/#operation/createRoomDeviceProfile) | `zoom_rooms:write:device_profile:admin` |
| [Create a device profile](/docs/api/rest/reference/zoom-rooms/ma/#operation/createRoomDeviceProfile) | `zoom_rooms:write:device_profile:master` |
| [Update Zoom Room settings](/docs/api/rest/reference/zoom-rooms/methods/#operation/updateZRSettings) | `zoom_rooms:update:room_settings:admin` |
| [Update Zoom Room settings](/docs/api/rest/reference/zoom-rooms/ma/#operation/updateZRSettings) | `zoom_rooms:update:room_settings:master` |
| [List Zoom Room devices](/docs/api/rest/reference/zoom-rooms/methods/#operation/listZRDevices) | `zoom_rooms:read:list_devices:admin` |
| [List Zoom Room devices](/docs/api/rest/reference/zoom-rooms/ma/#operation/listZRDevices) | `zoom_rooms:read:list_devices:master` |
| [Update E911 digital signage](/docs/api/rest/reference/zoom-rooms/methods/#operation/manageE911signage) | `zoom_rooms:update:room_controls:admin` |
| [Update E911 digital signage](/docs/api/rest/reference/zoom-rooms/ma/#operation/manageE911signage) | `zoom_rooms:update:room_controls:master` |
| [Get Zoom Room profile](/docs/api/rest/reference/zoom-rooms/methods/#operation/getZRProfile) | `zoom_rooms:read:room:admin` |
| [Get Zoom Room profile](/docs/api/rest/reference/zoom-rooms/ma/#operation/getZRProfile) | `zoom_rooms:read:room:master` |
| [Delete a Zoom Room](/docs/api/rest/reference/zoom-rooms/methods/#operation/deleteAZoomRoom) | `zoom_rooms:delete:room:admin` |
| [Delete a Zoom Room](/docs/api/rest/reference/zoom-rooms/ma/#operation/deleteAZoomRoom) | `zoom_rooms:delete:room:master` |
| [Get Zoom Rooms virtual controller URL](/docs/api/rest/reference/zoom-rooms/methods/#operation/getWebzrcUrl) | `zoom_rooms:read:virtual_controller:admin` |
| [Get Zoom Rooms virtual controller URL](/docs/api/rest/reference/zoom-rooms/ma/#operation/getWebzrcUrl) | `zoom_rooms:read:virtual_controller:admin` |
| [Update a Zoom Room profile](/docs/api/rest/reference/zoom-rooms/methods/#operation/updateRoomProfile) | `zoom_rooms:update:room:admin` |
| [Update a Zoom Room profile](/docs/api/rest/reference/zoom-rooms/ma/#operation/updateRoomProfile) | `zoom_rooms:update:room:master` |
| [Change a Zoom Room's location](/docs/api/rest/reference/zoom-rooms/methods/#operation/changeZRLocation) | `zoom_rooms:update:room_location:admin` |
| [Change a Zoom Room's location](/docs/api/rest/reference/zoom-rooms/ma/#operation/changeZRLocation) | `zoom_rooms:update:room_location:master` |
| [List device profiles](/docs/api/rest/reference/zoom-rooms/methods/#operation/getRoomProfiles) | `zoom_rooms:read:list_device_profiles:admin` |
| [List device profiles](/docs/api/rest/reference/zoom-rooms/ma/#operation/getRoomProfiles) | `zoom_rooms:read:list_device_profiles:master` |
| [Add a Zoom Room](/docs/api/rest/reference/zoom-rooms/methods/#operation/addARoom) | `zoom_rooms:write:room:admin` |
| [Add a Zoom Room](/docs/api/rest/reference/zoom-rooms/ma/#operation/addARoom) | `zoom_rooms:write:room:master` |
| [Get Zoom Room sensor data](/docs/api/rest/reference/zoom-rooms/methods/#operation/getZRSensorData) | `zoom_rooms:read:sensor_data:admin` |
| [Update a device profile](/docs/api/rest/reference/zoom-rooms/methods/#operation/updateDeviceProfile) | `zoom_rooms:update:device_profile:admin` |
| [Update a device profile](/docs/api/rest/reference/zoom-rooms/ma/#operation/updateDeviceProfile) | `zoom_rooms:update:device_profile:master` |
| [Get a device profile](/docs/api/rest/reference/zoom-rooms/methods/#operation/getRoomProfile) | `zoom_rooms:read:device_profile:admin` |
| [Get a device profile](/docs/api/rest/reference/zoom-rooms/ma/#operation/getRoomProfile) | `zoom_rooms:read:device_profile:master` |
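
Most endpoints appear twice: the `/methods/` link usually carries the `:admin` scope and the `/ma/` link the `:master` scope. The sketch below builds (but does not send) a List Zoom Rooms request for each variant. The base URL, the `/rooms` path, and the `/accounts/{accountId}` prefix for master account calls are assumptions to verify against the linked reference; the helper, token, and account ID are hypothetical.

```python
from typing import Optional
from urllib.parse import quote
from urllib.request import Request

BASE_URL = "https://api.zoom.us/v2"  # Assumption: REST API base URL.


def list_rooms_request(token: str, account_id: Optional[str] = None) -> tuple[Request, str]:
    """Hypothetical helper: return the request and the scope its variant lists."""
    if account_id is None:
        # Assumption: path for the app's own account.
        path, scope = "/rooms", "zoom_rooms:read:list_rooms:admin"
    else:
        # Assumption: master account calls address a sub-account by ID.
        path = f"/accounts/{quote(account_id, safe='')}/rooms"
        scope = "zoom_rooms:read:list_rooms:master"
    request = Request(BASE_URL + path, headers={"Authorization": f"Bearer {token}"}, method="GET")
    return request, scope


# Hypothetical token and sub-account ID.
request, scope = list_rooms_request("ACCESS_TOKEN", account_id="SUB_ACCOUNT_ID")
print(request.full_url)  # https://api.zoom.us/v2/accounts/SUB_ACCOUNT_ID/rooms
print(scope)             # zoom_rooms:read:list_rooms:master
```

Look scopes up instead of deriving them: the virtual controller URL endpoint lists `:admin` for both variants, and `room_control` and `room_controls` are listed for different endpoints.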

### Zoom Rooms Account

| API Endpoint | Granular Scopes |
|--------------|-----------------|
| [Get Zoom Room account profile](/docs/api/rest/reference/zoom-rooms/methods/#operation/getZRAccountProfile) | `zoom_rooms:read:account_profile:admin` |
| [Get Zoom Room account profile](/docs/api/rest/reference/zoom-rooms/ma/#operation/getZRAccountProfile) | `zoom_rooms:read:account_profile:master` |
| [Update Zoom Room account profile](/docs/api/rest/reference/zoom-rooms/methods/#operation/updateZRAccProfile) | `zoom_rooms:update:account_profile:admin` |
| [Update Zoom Room account profile](/docs/api/rest/reference/zoom-rooms/ma/#operation/updateZRAccProfile) | `zoom_rooms:update:account_profile:master` |
| [Get Zoom Room account settings](/docs/api/rest/reference/zoom-rooms/methods/#operation/getZRAccountSettings) | `zoom_rooms:read:account_settings:admin` |
| [Get Zoom Room account settings](/docs/api/rest/reference/zoom-rooms/ma/#operation/getZRAccountSettings) | `zoom_rooms:read:account_settings:master` |
| [Update Zoom Room account settings](/docs/api/rest/reference/zoom-rooms/methods/#operation/updateZoomRoomAccSettings) | `zoom_rooms:update:account_settings:admin` |
| [Update Zoom Room account settings](/docs/api/rest/reference/zoom-rooms/ma/#operation/updateZoomRoomAccSettings) | `zoom_rooms:update:account_settings:master` |

### Zoom Rooms Calendar

| API Endpoint | Granular Scopes |
|--------------|-----------------|
| [Start calendar service sync process](/docs/api/rest/reference/zoom-rooms/methods/#operation/syncACalendarService) | `zoom_rooms:update:calendar_service:admin` |
| [List calendar services](/docs/api/rest/reference/zoom-rooms/methods/#operation/getCalendarServices) | `zoom_rooms:read:list_calendar_services:admin` |
| [List calendar resources by calendar service](/docs/api/rest/reference/zoom-rooms/methods/#operation/getCalendarResourcesByServiceId) | `zoom_rooms:read:list_calendar_resources:admin` |
| [Add a calendar resource to a calendar service](/docs/api/rest/reference/zoom-rooms/methods/#operation/addACalendarResourceToCalendarService) | `zoom_rooms:write:calendar_resource:admin` |
| [Delete a calendar resource](/docs/api/rest/reference/zoom-rooms/methods/#operation/deleteACalendarResource) | `zoom_rooms:delete:calendar_resource:admin` |
| [Get a calendar resource by ID](/docs/api/rest/reference/zoom-rooms/methods/#operation/getCalendarResourceById) | `zoom_rooms:read:calendar_resource:admin` |
| [Delete a calendar service](/docs/api/rest/reference/zoom-rooms/methods/#operation/deleteACalendarService) | `zoom_rooms:delete:calendar_service:admin` |

### Zoom Rooms Content

| API Endpoint | Granular Scopes |
|--------------|-----------------|
| [List Digital Signage library playlist published rooms](/docs/api/rest/reference/zoom-rooms/methods/#operation/ListDigitalSignagelibraryplaylistpublishedrooms) | `zoom_rooms:read:digital_signage_library_playlists:admin` |
| [List Digital Signage library playlist published rooms](/docs/api/rest/reference/zoom-rooms/ma/#operation/ListDigitalSignagelibraryplaylistpublishedrooms) | `zoom_rooms:read:digital_signage_library_playlists:master` |
| [Add Zoom Rooms background image library content](/docs/api/rest/reference/zoom-rooms/methods/#operation/AddZoomRoomsBackgroundImageLibraryContent) | `zoom_rooms:write:background_library_content:admin` |
| [Update Zoom Rooms Background Image Library Folder](/docs/api/rest/reference/zoom-rooms/methods/#operation/UpdateaZoomRoomsBackgroundLibraryFolderName) | `zoom_rooms:update:background_library_folder:admin` |
| [List default Zoom Rooms background image library contents](/docs/api/rest/reference/zoom-rooms/methods/#operation/ListDefaultZoomRoomsBackgroundImageLibrarycontents) | `zoom_rooms:read:background_library_content:admin` |
| [Add a digital signage URL](/docs/api/rest/reference/zoom-rooms/methods/#operation/AddadigitalsignageURL) | `zoom_rooms:write:digital_signage_library_contents:admin` |
| [Add a digital signage URL](/docs/api/rest/reference/zoom-rooms/ma/#operation/AddadigitalsignageURL) | `zoom_rooms:write:digital_signage_library_contents:master` |
| [Update Digital Signage library playlist published rooms](/docs/api/rest/reference/zoom-rooms/methods/#operation/UpdateDigitalSignagelibraryplaylistpublishedrooms) | `zoom_rooms:write:digital_signage_library_playlists:admin` |
| [Update Digital Signage library playlist published rooms](/docs/api/rest/reference/zoom-rooms/ma/#operation/UpdateDigitalSignagelibraryplaylistpublishedrooms) | `zoom_rooms:write:digital_signage_library_playlists:master` |
| [Add Zoom Rooms Background Image Library Folder](/docs/api/rest/reference/zoom-rooms/methods/#operation/AddZoomRoomsBackgroundLibraryFolder) | `zoom_rooms:write:background_library_folder:admin` |
| [Delete Zoom Rooms Background Image Library Folder](/docs/api/rest/reference/zoom-rooms/methods/#operation/DeleteZoomRoomsBackgroundLibraryFolder) | `zoom_rooms:delete:background_library_folder:admin` |
| [Add a Digital Signage library playlist](/docs/api/rest/reference/zoom-rooms/methods/#operation/AddaDigitalSignagelibraryplaylist) | `zoom_rooms:write:digital_signage_library_playlists:admin` |
| [Add a Digital Signage library playlist](/docs/api/rest/reference/zoom-rooms/ma/#operation/AddaDigitalSignagelibraryplaylist) | `zoom_rooms:write:digital_signage_library_playlists:master` |
| [Delete Digital Signage library playlist](/docs/api/rest/reference/zoom-rooms/methods/#operation/DeleteDigitalSignagelibraryplaylist) | `zoom_rooms:write:digital_signage_library_playlists:admin` |
| [Delete Digital Signage library playlist](/docs/api/rest/reference/zoom-rooms/ma/#operation/DeleteDigitalSignagelibraryplaylist) | `zoom_rooms:write:digital_signage_library_playlists:master` |
| [Update Digital Signage library playlist content items](/docs/api/rest/reference/zoom-rooms/methods/#operation/UpdateDigitalSignagelibraryplaylistcontentitems) | `zoom_rooms:write:digital_signage_library_playlists:admin` |
| [Update Digital Signage library playlist content items](/docs/api/rest/reference/zoom-rooms/ma/#operation/UpdateDigitalSignagelibraryplaylistcontentitems) | `zoom_rooms:write:digital_signage_library_playlists:master` |
| [Get Zoom Rooms Background Image Library Folder](/docs/api/rest/reference/zoom-rooms/methods/#operation/GetZoomRoomsBackgroundLibraryFolder) | `zoom_rooms:read:background_library_folder:admin` |
| [Update a Digital Signage content item's attributes](/docs/api/rest/reference/zoom-rooms/methods/#operation/Updateadigitalsignagecontentitemattributes) | `zoom_rooms:write:digital_signage_library_contents:admin` |
| [Update a Digital Signage content item's attributes](/docs/api/rest/reference/zoom-rooms/ma/#operation/Updateadigitalsignagecontentitemattributes) | `zoom_rooms:write:digital_signage_library_contents:master` |
| [List Zoom Rooms Background Image Library Folders](/docs/api/rest/reference/zoom-rooms/methods/#operation/ListZoomRoomsBackgroundLibraryFolders) | `zoom_rooms:read:background_library_folder:admin` |
| [List Digital Signage library playlists](/docs/api/rest/reference/zoom-rooms/methods/#operation/ListDigitalSignagelibraryplaylists) | `zoom_rooms:read:digital_signage_library_playlists:admin` |
| [List Digital Signage library playlists](/docs/api/rest/reference/zoom-rooms/ma/#operation/ListDigitalSignagelibraryplaylists) | `zoom_rooms:read:digital_signage_library_playlists:master` |
| [Update a digital signage content folder](/docs/api/rest/reference/zoom-rooms/methods/#operation/Updateadigitalsignagecontentfolder) | `zoom_rooms:write:digital_signage_library_contents:admin` |
| [Update a digital signage content folder](/docs/api/rest/reference/zoom-rooms/ma/#operation/Updateadigitalsignagecontentfolder) | `zoom_rooms:write:digital_signage_library_contents:master` |
| [Add a digital signage content folder](/docs/api/rest/reference/zoom-rooms/methods/#operation/Addadigitalsignagecontentfolder) | `zoom_rooms:write:digital_signage_library_contents:admin` |
| [Add a digital signage content folder](/docs/api/rest/reference/zoom-rooms/ma/#operation/Addadigitalsignagecontentfolder) | `zoom_rooms:write:digital_signage_library_contents:master` |
| [Get Digital Signage content folder](/docs/api/rest/reference/zoom-rooms/methods/#operation/Getdigitalsignagecontentfolderdetails) | `zoom_rooms:read:digital_signage_library_contents:admin` |
| [Get Digital Signage content folder](/docs/api/rest/reference/zoom-rooms/ma/#operation/Getdigitalsignagecontentfolderdetails) | `zoom_rooms:read:digital_signage_library_contents:master` |
| [Get Digital Signage library playlist content items](/docs/api/rest/reference/zoom-rooms/methods/#operation/GetDigitalSignagelibraryplaylistcontentitems) | `zoom_rooms:read:digital_signage_library_playlists:admin` |
| [Get Digital Signage library playlist content items](/docs/api/rest/reference/zoom-rooms/ma/#operation/GetDigitalSignagelibraryplaylistcontentitems) | `zoom_rooms:read:digital_signage_library_playlists:master` |
| [Get Digital Signage content item](/docs/api/rest/reference/zoom-rooms/methods/#operation/Getdigitalsignagecontentitem) | `zoom_rooms:read:digital_signage_library_contents:admin` |
| [Get Digital Signage content item](/docs/api/rest/reference/zoom-rooms/ma/#operation/Getdigitalsignagecontentitem) | `zoom_rooms:read:digital_signage_library_contents:master` |
| [Get Zoom Rooms background image library content](/docs/api/rest/reference/zoom-rooms/methods/#operation/GetZoomRoomsBackgroundImageLibraryContent) | `zoom_rooms:read:background_library_content:admin` |
| [List Zoom Rooms background image library contents](/docs/api/rest/reference/zoom-rooms/methods/#operation/ListZoomRoomsbackgroundimagelibrarycontents) | `zoom_rooms:read:background_library_content:admin` |
| [Get Digital Signage library playlist](/docs/api/rest/reference/zoom-rooms/methods/#operation/GetDigitalSignagelibraryplaylist) | `zoom_rooms:read:digital_signage_library_playlists:admin` |
| [Get Digital Signage library playlist](/docs/api/rest/reference/zoom-rooms/ma/#operation/GetDigitalSignagelibraryplaylist) | `zoom_rooms:read:digital_signage_library_playlists:master` |
| [Delete a Digital Signage content item](/docs/api/rest/reference/zoom-rooms/methods/#operation/Deleteadigitalsignagecontentitem) | `zoom_rooms:write:digital_signage_library_contents:admin` |
| [Delete a Digital Signage content item](/docs/api/rest/reference/zoom-rooms/ma/#operation/Deleteadigitalsignagecontentitem) | `zoom_rooms:write:digital_signage_library_contents:master` |
| [Add a digital signage image or video](/docs/api/rest/reference/zoom-rooms/methods/#operation/Adddigitalsignageimageorvideo) | `zoom_rooms:write:digital_signage_library_contents:admin` |
| [Add a digital signage image or video](/docs/api/rest/reference/zoom-rooms/ma/#operation/Adddigitalsignageimageorvideo) | `zoom_rooms:write:digital_signage_library_contents:master` |
| [Delete a Digital Signage content folder](/docs/api/rest/reference/zoom-rooms/methods/#operation/Deleteadigitalsignagecontentfolder) | `zoom_rooms:write:digital_signage_library_contents:admin` |
| [Delete a Digital Signage content folder](/docs/api/rest/reference/zoom-rooms/ma/#operation/Deleteadigitalsignagecontentfolder) | `zoom_rooms:write:digital_signage_library_contents:master` |
| [Update Zoom Rooms background image library content](/docs/api/rest/reference/zoom-rooms/methods/#operation/UpdateZoomRoomsBackgroundImageLibraryContent) | `zoom_rooms:update:background_library_content:admin` |
| [List Digital Signage content items](/docs/api/rest/reference/zoom-rooms/methods/#operation/GETListdigitalsignagecontentitems) | `zoom_rooms:read:digital_signage_library_contents:admin` |
| [List Digital Signage content items](/docs/api/rest/reference/zoom-rooms/ma/#operation/GETListdigitalsignagecontentitems) | `zoom_rooms:read:digital_signage_library_contents:master` |
| [Update a Digital Signage library playlist](/docs/api/rest/reference/zoom-rooms/methods/#operation/UpdateaDigitalSignagelibraryplaylist) | `zoom_rooms:write:digital_signage_library_playlists:admin` |
| [Update a Digital Signage library playlist](/docs/api/rest/reference/zoom-rooms/ma/#operation/UpdateaDigitalSignagelibraryplaylist) | `zoom_rooms:write:digital_signage_library_playlists:master` |
| [Update a Digital Signage image or video file](/docs/api/rest/reference/zoom-rooms/methods/#operation/Updateadigitalsignageimageorvideofile) | `zoom_rooms:write:digital_signage_library_contents:admin` |
| [Update a Digital Signage image or video file](/docs/api/rest/reference/zoom-rooms/ma/#operation/Updateadigitalsignageimageorvideofile) | `zoom_rooms:write:digital_signage_library_contents:master` |
| [Delete Zoom Rooms Background Image Library Content](/docs/api/rest/reference/zoom-rooms/methods/#operation/DeleteZoomRoomsBackgroundImageLibraryContent) | `zoom_rooms:delete:background_library_content:admin` |
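
Background image library endpoints use separate `write`, `update`, and `delete` scopes, while Digital Signage endpoints list a `write` scope for deletions too. A minimal sketch for a least-privilege review that flags deletions reachable without a `delete` scope. It assumes destructive operation IDs start with "Delete"; `ROWS` and the helper name are hypothetical.

```python
from collections import defaultdict

# (operation ID, scope) pairs copied from a subset of the Content rows.
ROWS = [
    ("AddadigitalsignageURL", "zoom_rooms:write:digital_signage_library_contents:admin"),
    ("Deleteadigitalsignagecontentitem", "zoom_rooms:write:digital_signage_library_contents:admin"),
    ("DeleteDigitalSignagelibraryplaylist", "zoom_rooms:write:digital_signage_library_playlists:admin"),
    ("DeleteZoomRoomsBackgroundImageLibraryContent", "zoom_rooms:delete:background_library_content:admin"),
]


def deletes_without_delete_scope(rows: list[tuple[str, str]]) -> dict[str, list[str]]:
    """Hypothetical helper: map each non-delete scope to the deletions it is listed for."""
    found: defaultdict[str, list[str]] = defaultdict(list)
    for operation, scope in rows:
        action = scope.split(":")[1]  # Second segment: read, write, update, or delete.
        # Assumption: destructive operation IDs start with "Delete".
        if operation.lower().startswith("delete") and action != "delete":
            found[scope].append(operation)
    return dict(found)


for scope, operations in deletes_without_delete_scope(ROWS).items():
    print(scope, operations)
```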

### Zoom Rooms Devices

| API Endpoint | Granular Scopes |
|--------------|-----------------|
| [Change Zoom Rooms app version](/docs/api/rest/reference/zoom-rooms/methods/#operation/changeZoomRoomsAppVersion) | `zoom_rooms:update:device_app_version:admin` |
| [Change Zoom Rooms app version](/docs/api/rest/reference/zoom-rooms/ma/#operation/changeZoomRoomsAppVersion) | `zoom_rooms:update:device_app_version:master` |
| [Delete a Zoom Room user device](/docs/api/rest/reference/zoom-rooms/methods/#operation/deleteDevice) | `zoom_rooms:delete:device:admin` |

### Zoom Rooms Location

| API Endpoint | Granular Scopes |
|--------------|-----------------|
| [Add a location](/docs/api/rest/reference/zoom-rooms/methods/#operation/addAZRLocation) | `zoom_rooms:write:location:admin` |
| [Add a location](/docs/api/rest/reference/zoom-rooms/ma/#operation/addAZRLocation) | `zoom_rooms:write:location:master` |
| [Get Zoom Room location structure](/docs/api/rest/reference/zoom-rooms/methods/#operation/getZRLocationStructure) | `zoom_rooms:read:location_hierarchy:admin` |
| [Get Zoom Room location structure](/docs/api/rest/reference/zoom-rooms/ma/#operation/getZRLocationStructure) | `zoom_rooms:read:location_hierarchy:master` |
| [Update Zoom Rooms location structure](/docs/api/rest/reference/zoom-rooms/methods/#operation/updateZoomRoomsLocationStructure) | `zoom_rooms:update:location_hierarchy:admin` |
| [Update Zoom Rooms location structure](/docs/api/rest/reference/zoom-rooms/ma/#operation/updateZoomRoomsLocationStructure) | `zoom_rooms:update:location_hierarchy:master` |
| [Delete a location](/docs/api/rest/reference/zoom-rooms/methods/#operation/deleteAZRLocation) | `zoom_rooms:write:location:admin` |
| [Delete a location](/docs/api/rest/reference/zoom-rooms/ma/#operation/deleteAZRLocation) | `zoom_rooms:write:location:master` |
| [Change the assigned parent location](/docs/api/rest/reference/zoom-rooms/methods/#operation/changeParentLocation) | `zoom_rooms:update:location:admin` |
| [Change the assigned parent location](/docs/api/rest/reference/zoom-rooms/ma/#operation/changeParentLocation) | `zoom_rooms:update:location:master` |
| [List Zoom Room locations](/docs/api/rest/reference/zoom-rooms/methods/#operation/listZRLocations) | `zoom_rooms:read:list_locations:admin` |
| [List Zoom Room locations](/docs/api/rest/reference/zoom-rooms/ma/#operation/listZRLocations) | `zoom_rooms:read:list_locations:master` |
| [Update location settings](/docs/api/rest/reference/zoom-rooms/methods/#operation/updateZRLocationSettings) | `zoom_rooms:update:location_settings:admin` |
| [Update location settings](/docs/api/rest/reference/zoom-rooms/ma/#operation/updateZRLocationSettings) | `zoom_rooms:update:location_settings:master` |
| [Get location settings](/docs/api/rest/reference/zoom-rooms/methods/#operation/getZRLocationSettings) | `zoom_rooms:read:location_settings:admin` |
| [Get location settings](/docs/api/rest/reference/zoom-rooms/ma/#operation/getZRLocationSettings) | `zoom_rooms:read:location_settings:master` |
| [Update Zoom Room location profile](/docs/api/rest/reference/zoom-rooms/methods/#operation/updateZRLocationProfile) | `zoom_rooms:update:location:admin` |
| [Update Zoom Room location profile](/docs/api/rest/reference/zoom-rooms/ma/#operation/updateZRLocationProfile) | `zoom_rooms:update:location:master` |
| [Get Zoom Room location profile](/docs/api/rest/reference/zoom-rooms/methods/#operation/getZRLocationProfile) | `zoom_rooms:read:location:admin` |
| [Get Zoom Room location profile](/docs/api/rest/reference/zoom-rooms/ma/#operation/getZRLocationProfile) | `zoom_rooms:read:location:master` |

### Zoom Rooms Tags

| API Endpoint | Granular Scopes |
|--------------|-----------------|
| [Assign Tags to Zoom Rooms By Location ID](/docs/api/rest/reference/zoom-rooms/methods/#operation/AssignTagsToZoomRoomsByLocationID) | `zoom_rooms:update:room_tag:admin` |
| [List all Zoom Room Tags](/docs/api/rest/reference/zoom-rooms/methods/#operation/listZoomRoomTags) | `zoom_rooms:read:list_tags:admin` |
| [Assign Tags to a Zoom Room](/docs/api/rest/reference/zoom-rooms/methods/#operation/AssignTagsToAZoomRoom) | `zoom_rooms:update:room_tag:admin` |
| [Create a new Zoom Rooms Tag](/docs/api/rest/reference/zoom-rooms/methods/#operation/createZoomRoomTag) | `zoom_rooms:write:tag:admin` |
| [Delete Tag](/docs/api/rest/reference/zoom-rooms/methods/#operation/deleteZoomRoomTag) | `zoom_rooms:delete:tag:admin` |
| [Unassign Tags from a Zoom Room](/docs/api/rest/reference/zoom-rooms/methods/#operation/unassignZoomRoomTag) | `zoom_rooms:delete:room_tag:admin` |
| [Edit Tag](/docs/api/rest/reference/zoom-rooms/methods/#operation/editZoomRoomTag) | `zoom_rooms:update:tag:admin` |
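
Every row has the same layout (a linked endpoint name, then backticked scopes), so the tables can be turned into a lookup instead of being retyped. A minimal sketch, assuming each data row links to a `#operation/` anchor; `parse_row` and its output keys are hypothetical.

```python
import re
from typing import Optional

# Assumption: rows look like "| [name](link#operation/id) | scopes |".
ROW = re.compile(r"^\| \[(?P<name>.+)\]\((?P<link>[^)]+)\) \| (?P<scopes>.+) \|$")


def parse_row(line: str) -> Optional[dict]:
    """Hypothetical helper: parse a data row; header and separator rows give None."""
    match = ROW.match(line.strip())
    if match is None:
        return None
    return {
        "name": match["name"],
        # Keep everything after the anchor, since some operation IDs contain "/".
        "operation": match["link"].split("#operation/", 1)[1],
        "scopes": re.findall(r"`([^`]+)`", match["scopes"]),
    }


row = (
    "| [Edit Tag](/docs/api/rest/reference/zoom-rooms/methods/#operation/editZoomRoomTag)"
    " | `zoom_rooms:update:tag:admin` |"
)
print(parse_row(row))
# {'name': 'Edit Tag', 'operation': 'editZoomRoomTag', 'scopes': ['zoom_rooms:update:tag:admin']}
```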

## Zoom Scheduler


### Routing Forms

| API Endpoint | Granular Scopes |
|--------------|-----------------|
| [Get routing response](/docs/api/rest/reference/phone/methods/#operation/Getroutingresponse) | `scheduler:read:routing`, `scheduler:read:routing:admin` |

### Analytics

| API Endpoint | Granular Scopes |
|--------------|-----------------|
| [Report analytics](/docs/api/rest/reference/phone/methods/#operation/report_analytics) | `scheduler:read:analytics`, `scheduler:read:analytics:admin` |

### Availability

| API Endpoint | Granular Scopes |
|--------------|-----------------|
| [Get availability](/docs/api/rest/reference/phone/methods/#operation/get_availability) | `scheduler:read:availability`, `scheduler:read:availability:admin` |
| [Patch availability](/docs/api/rest/reference/phone/methods/#operation/patch_availability) | `scheduler:update:availability`, `scheduler:update:availability:admin` |
| [Insert availability](/docs/api/rest/reference/phone/methods/#operation/insert_availability) | `scheduler:write:availability`, `scheduler:write:availability:admin` |
| [Delete availability](/docs/api/rest/reference/phone/methods/#operation/delete_availability) | `scheduler:delete:availability`, `scheduler:delete:availability:admin` |
| [List availability](/docs/api/rest/reference/phone/methods/#operation/list_availability) | `scheduler:read:list_availability`, `scheduler:read:list_availability:admin` |

### Scheduled Events

| API Endpoint | Granular Scopes |
|--------------|-----------------|
| [Patch scheduled events](/docs/api/rest/reference/phone/methods/#operation/patch_scheduled_events) | `scheduler:update:scheduled_event`, `scheduler:update:scheduled_event:admin` |
| [Get scheduled events](/docs/api/rest/reference/phone/methods/#operation/get_scheduled_events) | `scheduler:read:scheduled_event`, `scheduler:read:scheduled_event:admin` |
| [Get scheduled event attendee](/docs/api/rest/reference/phone/methods/#operation/get_scheduled_event_attendee) | `scheduler:read:scheduled_event_attendee`, `scheduler:read:scheduled_event_attendee:admin` |
| [List scheduled events](/docs/api/rest/reference/phone/methods/#operation/list_scheduled_events) | `scheduler:read:list_scheduled_events`, `scheduler:read:list_scheduled_events:admin` |
| [Delete scheduled events](/docs/api/rest/reference/phone/methods/#operation/delete_scheduled_events) | `scheduler:delete:scheduled_event`, `scheduler:delete:scheduled_event:admin` |

### Schedules

| API Endpoint | Granular Scopes |
|--------------|-----------------|
| [List schedules](/docs/api/rest/reference/phone/methods/#operation/list_schedules) | `scheduler:read:list_schedule`, `scheduler:read:list_schedule:admin` |
| [Patch schedules](/docs/api/rest/reference/phone/methods/#operation/patch_schedule) | `scheduler:update:patch_schedule`, `scheduler:update:patch_schedule:admin` |
| [Insert schedules](/docs/api/rest/reference/phone/methods/#operation/insert_schedule) | `scheduler:write:insert_schedule`, `scheduler:write:insert_schedule:admin` |
| [Get schedules](/docs/api/rest/reference/phone/methods/#operation/get_schedule) | `scheduler:read:get_schedule`, `scheduler:read:get_schedule:admin` |
| [Delete schedules](/docs/api/rest/reference/phone/methods/#operation/delete_schedules) | `scheduler:delete:delete_schedule`, `scheduler:delete:delete_schedule:admin` |

### Scheduling Links

| API Endpoint | Granular Scopes |
|--------------|-----------------|
| [Single use link](/docs/api/rest/reference/phone/methods/#operation/single_use_link) | `scheduler:write:single_use_link`, `scheduler:write:single_use_link:admin` |

### Shares

| API Endpoint | Granular Scopes |
|--------------|-----------------|
| [Create shares](/docs/api/rest/reference/phone/methods/#operation/create_shares) | `scheduler:write:share`, `scheduler:write:share:admin` |

### Team

| API Endpoint | Granular Scopes |
|--------------|-----------------|
| [List team](/docs/api/rest/reference/phone/methods/#operation/Listteam) | `scheduler:read:get_schedule`, `scheduler:read:get_schedule:admin` |

### Users

| API Endpoint | Granular Scopes |
|--------------|-----------------|
| [Get user](/docs/api/rest/reference/phone/methods/#operation/get_user) | `scheduler:read:user`, `scheduler:read:user:admin` |

## Zoom User


### Divisions

| API Endpoint | Granular Scopes |
|--------------|-----------------|
| [Create a division](/docs/api/rest/reference/user/methods/#operation/Createadivision) | `division:write:division:admin` |
| [Get a division](/docs/api/rest/reference/user/methods/#operation/Getdivision) | `division:read:division:admin` |
| [List divisions](/docs/api/rest/reference/user/methods/#operation/listDivisions) | `division:read:list_divisions:admin` |
| [List division members](/docs/api/rest/reference/user/methods/#operation/listDivisionMembers) | `division:read:member:admin` |
| [Delete a division](/docs/api/rest/reference/user/methods/#operation/Deletedivision) | `division:delete:division:admin` |
| [Assign a division](/docs/api/rest/reference/user/methods/#operation/assigndivisionMember) | `division:write:member:admin` |
| [Update a division](/docs/api/rest/reference/user/methods/#operation/Updateadivision) | `division:update:division:admin` |

### Groups

| API Endpoint | Granular Scopes |
|--------------|-----------------|
| [Delete Virtual Background files](/docs/api/rest/reference/user/methods/#operation/delGroupVB) | `group:delete:virtual_background_files:admin` |
| [Delete Virtual Background files](/docs/api/rest/reference/user/ma/#operation/delGroupVB) | `group:delete:virtual_background_files:master` |
| [Upload Virtual Background files](/docs/api/rest/reference/user/methods/#operation/uploadGroupVB) | `group:write:virtual_background_files:admin` |
| [Upload Virtual Background files](/docs/api/rest/reference/user/ma/#operation/uploadGroupVB) | `group:write:virtual_background_files:master` |
| [List group channels](/docs/api/rest/reference/user/methods/#operation/groupChannels) | `group:read:list_channels:admin` |
| [List group channels](/docs/api/rest/reference/user/ma/#operation/groupChannels) | `group:read:list_channels:master` |
| [Add group members](/docs/api/rest/reference/user/methods/#operation/groupMembersCreate) | `group:write:member:admin` |
| [Add group members](/docs/api/rest/reference/user/ma/#operation/groupMembersCreate) | `group:write:member:master` |
| [Delete a group admin](/docs/api/rest/reference/user/methods/#operation/groupAdminsDelete) | `group:delete:administrator:admin` |
| [Delete a group admin](/docs/api/rest/reference/user/ma/#operation/groupAdminsDelete) | `group:delete:administrator:master` |
| [Update a group](/docs/api/rest/reference/user/methods/#operation/groupUpdate) | `group:update:group:admin` |
| [Update a group](/docs/api/rest/reference/user/ma/#operation/groupUpdate) | `group:update:group:master` |
| [Update locked settings](/docs/api/rest/reference/user/methods/#operation/groupLockedSettings) | `group:update:lock_settings:admin` |
| [Update locked settings](/docs/api/rest/reference/user/ma/#operation/groupLockedSettings) | `group:update:lock_settings:master` |
| [Create a group](/docs/api/rest/reference/user/methods/#operation/groupCreate) | `group:write:group:admin` |
| [Create a group](/docs/api/rest/reference/user/ma/#operation/groupCreate) | `group:write:group:master` |
| [Get locked settings](/docs/api/rest/reference/user/methods/#operation/getGroupLockSettings) | `group:read:lock_settings:admin` |
| [Get locked settings](/docs/api/rest/reference/user/ma/#operation/getGroupLockSettings) | `group:read:lock_settings:master` |
| [Update a group's settings](/docs/api/rest/reference/user/methods/#operation/updateGroupSettings) | `group:update:settings:admin` |
| [Update a group's settings](/docs/api/rest/reference/user/ma/#operation/updateGroupSettings) | `group:update:settings:master` |
| [Update a group's webinar registration settings](/docs/api/rest/reference/user/methods/#operation/groupSettingsRegistrationUpdate) | `group:update:registration_settings:admin` |
| [Update a group's webinar registration settings](/docs/api/rest/reference/user/ma/#operation/groupSettingsRegistrationUpdate) | `group:update:registration_settings:master` |
| [List group admins](/docs/api/rest/reference/user/methods/#operation/groupAdmins) | `group:read:administrator:admin` |
| [List group admins](/docs/api/rest/reference/user/ma/#operation/groupAdmins) | `group:read:administrator:master` |
| [Delete a group member](/docs/api/rest/reference/user/methods/#operation/groupMembersDelete) | `group:delete:member:admin` |
| [Delete a group member](/docs/api/rest/reference/user/ma/#operation/groupMembersDelete) | `group:delete:member:master` |
| [List groups](/docs/api/rest/reference/user/methods/#operation/groups) | `group:read:list_groups:admin` |
| [List groups](/docs/api/rest/reference/user/ma/#operation/groups) | `group:read:list_groups:master` |
| [Get a group](/docs/api/rest/reference/user/methods/#operation/group) | `group:read:group:admin` |
| [Get a group](/docs/api/rest/reference/user/ma/#operation/group) | `group:read:group:master` |
| [Get a group's settings](/docs/api/rest/reference/user/methods/#operation/getGroupSettings) | `group:read:settings:admin` |
| [Get a group's settings](/docs/api/rest/reference/user/ma/#operation/getGroupSettings) | `group:read:settings:master` |
| [Add group admins](/docs/api/rest/reference/user/methods/#operation/groupAdminsCreate) | `group:write:administrator:admin` |
| [List group members](/docs/api/rest/reference/user/methods/#operation/groupMembers) | `group:read:list_members:admin` |
| [List group members](/docs/api/rest/reference/user/ma/#operation/groupMembers) | `group:read:list_members:master` |
| [Update a group member](/docs/api/rest/reference/user/methods/#operation/updateAGroupMember) | `group:update:member:admin` |
| [Update a group member](/docs/api/rest/reference/user/ma/#operation/updateAGroupMember) | `group:update:member:master` |
| [Delete a group](/docs/api/rest/reference/user/methods/#operation/groupDelete) | `group:delete:group:admin` |
| [Delete a group](/docs/api/rest/reference/user/ma/#operation/groupDelete) | `group:delete:group:master` |
| [Get a group's webinar registration settings](/docs/api/rest/reference/user/methods/#operation/groupSettingsRegistration) | `group:read:registration_settings:admin` |
| [Get a group's webinar registration settings](/docs/api/rest/reference/user/ma/#operation/groupSettingsRegistration) | `group:read:registration_settings:master` |
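
Most group operations appear twice: once under a `/methods/` link with an `:admin` scope and once under a `/ma/` link with a `:master` scope. `groupAdminsCreate` has only the `/methods/` row, so a `:master` scope should be looked up rather than derived by swapping suffixes. A minimal sketch, assuming rows keep the layout used here; `index_rows` and the regular expression are hypothetical.

```python
import re
from typing import Dict, List, Tuple

# Three rows copied from the table.
SAMPLE = """\
| [List groups](/docs/api/rest/reference/user/methods/#operation/groups) | `group:read:list_groups:admin` |
| [List groups](/docs/api/rest/reference/user/ma/#operation/groups) | `group:read:list_groups:master` |
| [Add group admins](/docs/api/rest/reference/user/methods/#operation/groupAdminsCreate) | `group:write:administrator:admin` |
"""

# Assumption: each row links to .../methods/#operation/<id> or .../ma/#operation/<id>.
ROW = re.compile(r"/(methods|ma)/#operation/([^)]+)\) \| (.+) \|$")


def index_rows(text: str) -> Dict[Tuple[str, str], List[str]]:
    """Map (operation ID, link family) to the scopes listed in that row."""
    index = {}
    for line in text.splitlines():
        match = ROW.search(line)
        if match:
            family, operation, cell = match.groups()
            # Scopes are the backtick-quoted values in the second column.
            index[(operation, family)] = re.findall(r"`([^`]+)`", cell)
    return index


index = index_rows(SAMPLE)
print(index[("groups", "ma")])                 # ['group:read:list_groups:master']
print(index.get(("groupAdminsCreate", "ma")))  # None
```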

### Users

| API Endpoint | Granular Scopes |
|--------------|-----------------|
| [List a user's collaboration devices](/docs/api/rest/reference/user/methods/#operation/listCollaborationDevices) | `user:read:list_collaboration_devices`, `user:read:list_collaboration_devices:admin` |
| [Get meeting summary templates](/docs/api/rest/reference/user/methods/#operation/Getmeetingsummarytemplates) | `user:read:settings`, `user:read:settings:admin` |
| [Get user permissions](/docs/api/rest/reference/user/methods/#operation/userPermission) | `user:read:list_permissions`, `user:read:list_permissions:admin` |
| [Get user permissions](/docs/api/rest/reference/user/ma/#operation/userPermission) | `user:read:list_permissions:master` |
| [Delete a scheduler](/docs/api/rest/reference/user/methods/#operation/userSchedulerDelete) | `user:delete:scheduler`, `user:delete:scheduler:admin` |
| [Delete a scheduler](/docs/api/rest/reference/user/ma/#operation/userSchedulerDelete) | `user:delete:scheduler:master` |
| [Get user settings](/docs/api/rest/reference/user/methods/#operation/userSettings) | `user:read:settings`, `user:read:settings:admin` |
| [Get user settings](/docs/api/rest/reference/user/ma/#operation/userSettings) | `user:read:settings:master` |
| [Add assistants](/docs/api/rest/reference/user/methods/#operation/userAssistantCreate) | `user:write:assistant`, `user:write:assistant:admin` |
| [Add assistants](/docs/api/rest/reference/user/ma/#operation/userAssistantCreate) | `user:write:assistant:master` |
| [Update a user's presence status](/docs/api/rest/reference/user/methods/#operation/updatePresenceStatus) | `user:update:presence_status`, `user:update:presence_status:admin` |
| [Get a user](/docs/api/rest/reference/user/methods/#operation/user) | `user:read:user`, `user:read:user:admin` |
| [Get a user](/docs/api/rest/reference/user/ma/#operation/user) | `user:read:user:master` |
| [Upload a user's profile picture](/docs/api/rest/reference/user/methods/#operation/userPicture) | `user:write:profile_picture`, `user:write:profile_picture:admin` |
| [Upload a user's profile picture](/docs/api/rest/reference/user/ma/#operation/userPicture) | `user:write:profile_picture:master` |
| [Update user status](/docs/api/rest/reference/user/methods/#operation/userStatus) | `user:update:status`, `user:update:status:admin` |
| [Update user status](/docs/api/rest/reference/user/ma/#operation/userStatus) | `user:update:status:master` |
| [Get user summary](/docs/api/rest/reference/user/methods/#operation/userSummary) | `user:read:summary:admin` |
| [Get user summary](/docs/api/rest/reference/user/ma/#operation/userSummary) | `user:read:summary:master` |
| [Delete user schedulers](/docs/api/rest/reference/user/methods/#operation/userSchedulersDelete) | `user:delete:scheduler`, `user:delete:scheduler:admin` |
| [Delete user schedulers](/docs/api/rest/reference/user/ma/#operation/userSchedulersDelete) | `user:delete:scheduler:master` |
| [Get a user presence status](/docs/api/rest/reference/user/methods/#operation/getUserPresenceStatus) | `user:read:presence_status`, `user:read:presence_status:admin` |
| [List user schedulers](/docs/api/rest/reference/user/methods/#operation/userSchedulers) | `user:read:list_schedulers`, `user:read:list_schedulers:admin` |
| [List user schedulers](/docs/api/rest/reference/user/ma/#operation/userSchedulers) | `user:read:list_schedulers:master` |
| [Delete a user assistant](/docs/api/rest/reference/user/methods/#operation/userAssistantDelete) | `user:delete:assistant`, `user:delete:assistant:admin` |
| [Delete a user assistant](/docs/api/rest/reference/user/ma/#operation/userAssistantDelete) | `user:delete:assistant:master` |
| [Delete user assistants](/docs/api/rest/reference/user/methods/#operation/userAssistantsDelete) | `user:delete:assistant`, `user:delete:assistant:admin` |
| [Delete user assistants](/docs/api/rest/reference/user/ma/#operation/userAssistantsDelete) | `user:delete:assistant:master` |
| [List user assistants](/docs/api/rest/reference/user/methods/#operation/userAssistants) | `user:read:list_assistants`, `user:read:list_assistants:admin` |
| [List user assistants](/docs/api/rest/reference/user/ma/#operation/userAssistants) | `user:read:list_assistants:master` |
| [Delete a user](/docs/api/rest/reference/user/methods/#operation/userDelete) | `user:delete:user`, `user:delete:user:admin` |
| [Delete a user](/docs/api/rest/reference/user/ma/#operation/userDelete) | `user:delete:user:master` |
| [Get the user's ZAK](/docs/api/rest/reference/user/methods/#operation/userZak) | `user:read:zak`, `user:read:zak:admin` |
| [Update a user's email](/docs/api/rest/reference/user/methods/#operation/userEmailUpdate) | `user:update:email`, `user:update:email:admin` |
| [Update a user's email](/docs/api/rest/reference/user/ma/#operation/userEmailUpdate) | `user:update:email:master` |
| [List users](/docs/api/rest/reference/user/methods/#operation/users) | `user:read:list_users:admin` |
| [List users](/docs/api/rest/reference/user/ma/#operation/users) | `user:read:list_users:master` |
| [Revoke a user's SSO token](/docs/api/rest/reference/user/methods/#operation/userSSOTokenDelete) | `user:delete:token`, `user:delete:token:admin` |
| [Revoke a user's SSO token](/docs/api/rest/reference/user/ma/#operation/userSSOTokenDelete) | `user:delete:token:master` |
| [Update a user](/docs/api/rest/reference/user/methods/#operation/userUpdate) | `user:update:user`, `user:update:user:admin` |
| [Update a user](/docs/api/rest/reference/user/ma/#operation/userUpdate) | `user:update:user:master` |
| [Delete Virtual Background files](/docs/api/rest/reference/user/methods/#operation/delUserVB) | `user:delete:virtual_background_files`, `user:delete:virtual_background_files:admin` |
| [Delete Virtual Background files](/docs/api/rest/reference/user/ma/#operation/delUserVB) | `user:delete:virtual_background_files:master` |
| [Upload Virtual Background files](/docs/api/rest/reference/user/methods/#operation/uploadVBuser) | `user:write:virtual_background_files`, `user:write:virtual_background_files:admin` |
| [Upload Virtual Background files](/docs/api/rest/reference/user/ma/#operation/uploadVBuser) | `user:write:virtual_background_files:master` |
| [Get a user's token](/docs/api/rest/reference/user/methods/#operation/userToken) | `user:read:token`, `user:read:token:admin` |
| [Get a user's token](/docs/api/rest/reference/user/ma/#operation/userToken) | `user:read:token:master` |
| [Bulk update features for users](/docs/api/rest/reference/user/methods/#operation/bulkUpdateFeature) | `user:write:feature:admin` |
| [Bulk update features for users](/docs/api/rest/reference/user/ma/#operation/bulkUpdateFeature) | `user:write:feature:master` |
| [Update user settings](/docs/api/rest/reference/user/methods/#operation/userSettingsUpdate) | `user:update:settings`, `user:update:settings:admin` |
| [Update user settings](/docs/api/rest/reference/user/ma/#operation/userSettingsUpdate) | `user:update:settings:master` |
| [Create users](/docs/api/rest/reference/user/methods/#operation/userCreate) | `user:write:user:admin` |
| [Create users](/docs/api/rest/reference/user/ma/#operation/userCreate) | `user:write:user:master` |
| [Get collaboration device detail](/docs/api/rest/reference/user/methods/#operation/getCollaborationDevice) | `user:read:collaboration_device`, `user:read:collaboration_device:admin` |
| [Check a user's PM room](/docs/api/rest/reference/user/methods/#operation/userVanityName) | `user:read:pm_room`, `user:read:pm_room:admin` |
| [Update a user's password](/docs/api/rest/reference/user/methods/#operation/userPassword) | `user:update:password`, `user:update:password:admin` |
| [Update a user's password](/docs/api/rest/reference/user/ma/#operation/userPassword) | `user:update:password:master` |
| [Check a user email](/docs/api/rest/reference/user/methods/#operation/userEmail) | `user:read:email`, `user:read:email:admin` |
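
Many rows list two scopes, such as `user:read:user` and `user:read:user:admin`. The sketch below checks a token's granted scopes against a row before making a call. It assumes that any one listed scope is sufficient and that granted scopes arrive as a space-delimited string, as in OAuth 2.0. `ACCEPTED` and `can_call` are hypothetical names.

```python
# Operation IDs and scopes taken from the /methods/ rows of the table.
ACCEPTED = {
    "user": {"user:read:user", "user:read:user:admin"},
    "users": {"user:read:list_users:admin"},
    "userZak": {"user:read:zak", "user:read:zak:admin"},
}


def can_call(operation: str, granted_scope: str) -> bool:
    """Return True if the token holds at least one accepted scope."""
    # Assumption: granted_scope is space-delimited, and one match is enough.
    granted = set(granted_scope.split())
    return not granted.isdisjoint(ACCEPTED[operation])


token_scope = "user:read:user user:read:zak"  # hypothetical token contents
print(can_call("user", token_scope))   # True
print(can_call("users", token_scope))  # False
```

Comparing whole scope strings, rather than prefixes, keeps `user:read:user` from being mistaken for `user:read:user:admin`.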

## Zoom Video Management


### Channels

| API Endpoint | Granular Scopes |
|--------------|-----------------|
| [Update channel](/docs/api/rest/reference/https:/developers.zoom.us/docs/api/methods/#operation/UpdateVideoChannel) | `video_mgmt:update:channel`, `video_mgmt:update:channel:admin` |
| [List channels](/docs/api/rest/reference/https:/developers.zoom.us/docs/api/methods/#operation/listVideoChannels) | `video_mgmt:read:list_channels`, `video_mgmt:read:list_channels:admin` |
| [Get channel details](/docs/api/rest/reference/https:/developers.zoom.us/docs/api/methods/#operation/getChannelDetail) | `video_mgmt:read:channel`, `video_mgmt:read:channel:admin` |
| [Channel actions](/docs/api/rest/reference/https:/developers.zoom.us/docs/api/methods/#operation/channelActions) | `video_mgmt:update:channel`, `video_mgmt:update:channel:admin` |
| [Create a channel](/docs/api/rest/reference/https:/developers.zoom.us/docs/api/methods/#operation/createChannel) | `video_mgmt:write:channel`, `video_mgmt:write:channel:admin` |
| [Delete channel](/docs/api/rest/reference/https:/developers.zoom.us/docs/api/methods/#operation/DeleteChannel) | `video_mgmt:delete:channel`, `video_mgmt:delete:channel:admin` |
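
One scope can cover several endpoints: `video_mgmt:update:channel` is listed for both Update channel and Channel actions. A reverse index makes that visible when reviewing what a grant allows. This is a minimal sketch over three rows of the table; `ENDPOINT_SCOPES` and `endpoints_by_scope` are hypothetical names.

```python
from collections import defaultdict
from typing import Dict, List

# Operation IDs and scopes copied from three rows of the table.
ENDPOINT_SCOPES = {
    "UpdateVideoChannel": ["video_mgmt:update:channel", "video_mgmt:update:channel:admin"],
    "channelActions": ["video_mgmt:update:channel", "video_mgmt:update:channel:admin"],
    "DeleteChannel": ["video_mgmt:delete:channel", "video_mgmt:delete:channel:admin"],
}


def endpoints_by_scope(table: Dict[str, List[str]]) -> Dict[str, List[str]]:
    """Invert endpoint -> scopes into scope -> endpoints (hypothetical helper)."""
    inverted = defaultdict(list)
    for endpoint, scopes in table.items():
        for scope in scopes:
            inverted[scope].append(endpoint)
    return dict(inverted)


print(endpoints_by_scope(ENDPOINT_SCOPES)["video_mgmt:update:channel"])
# ['UpdateVideoChannel', 'channelActions']
```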

### Permissions

| API Endpoint | Granular Scopes |
|--------------|-----------------|
| [List channel permissions](/docs/api/rest/reference/https:/developers.zoom.us/docs/api/methods/#operation/listChannelPermissions) | `video_mgmt:read:list_permissions`, `video_mgmt:read:list_permissions:admin` |
| [Update channel permissions](/docs/api/rest/reference/https:/developers.zoom.us/docs/api/methods/#operation/updateChannelPermissions) | `video_mgmt:update:permissions`, `video_mgmt:update:permissions:admin` |
| [Create channel permissions](/docs/api/rest/reference/https:/developers.zoom.us/docs/api/methods/#operation/createChannelPermissions) | `video_mgmt:write:permissions`, `video_mgmt:write:permissions:admin` |
| [Delete channel permissions](/docs/api/rest/reference/https:/developers.zoom.us/docs/api/methods/#operation/DeleteChannelPermissions) | `video_mgmt:delete:permissions`, `video_mgmt:delete:permissions:admin` |

### Playlists

| API Endpoint | Granular Scopes |
|--------------|-----------------|
| [Delete playlist](/docs/api/rest/reference/https:/developers.zoom.us/docs/api/methods/#operation/DeletePlaylist) | `video_mgmt:delete:playlist`, `video_mgmt:delete:playlist:admin` |
| [Add channel playlists](/docs/api/rest/reference/https:/developers.zoom.us/docs/api/methods/#operation/AddChannelPlaylists) | `video_mgmt:write:channel_playlists`, `video_mgmt:write:channel_playlists:admin` |
| [List playlists](/docs/api/rest/reference/https:/developers.zoom.us/docs/api/methods/#operation/ListPlaylists) | `video_mgmt:read:list_playlists`, `video_mgmt:read:list_playlists:admin` |
| [List channel playlists](/docs/api/rest/reference/https:/developers.zoom.us/docs/api/methods/#operation/ListChannelPlaylists) | `video_mgmt:read:list_channel_playlists`, `video_mgmt:read:list_channel_playlists:admin` |
| [Create a playlist](/docs/api/rest/reference/https:/developers.zoom.us/docs/api/methods/#operation/createPlaylist) | `video_mgmt:write:playlist`, `video_mgmt:write:playlist:admin` |
| [Delete channel playlists](/docs/api/rest/reference/https:/developers.zoom.us/docs/api/methods/#operation/DeleteChannelPlaylists) | `video_mgmt:delete:channel_playlists`, `video_mgmt:delete:channel_playlists:admin` |
| [Update playlist](/docs/api/rest/reference/https:/developers.zoom.us/docs/api/methods/#operation/UpdatePlaylist) | `video_mgmt:update:playlist`, `video_mgmt:update:playlist:admin` |

### Videos

| API Endpoint | Granular Scopes |
|--------------|-----------------|
| [List playlist videos](/docs/api/rest/reference/https:/developers.zoom.us/docs/api/methods/#operation/ListPlaylistVideos) | `video_mgmt:read:list_playlist_videos`, `video_mgmt:read:list_playlist_videos:admin` |
| [Delete playlist videos](/docs/api/rest/reference/https:/developers.zoom.us/docs/api/methods/#operation/DeletePlaylistVideos) | `video_mgmt:delete:playlist_videos`, `video_mgmt:delete:playlist_videos:admin` |
| [Add playlist videos](/docs/api/rest/reference/https:/developers.zoom.us/docs/api/methods/#operation/AddPlaylistVideos) | `video_mgmt:write:playlist_videos`, `video_mgmt:write:playlist_videos:admin` |
| [List all videos](/docs/api/rest/reference/https:/developers.zoom.us/docs/api/methods/#operation/ListAllVideos) | `video_mgmt:read:list_videos`, `video_mgmt:read:list_videos:admin` |
| [Add channel videos](/docs/api/rest/reference/https:/developers.zoom.us/docs/api/methods/#operation/AddChannelVideos) | `video_mgmt:write:channel_videos`, `video_mgmt:write:channel_videos:admin` |
| [List channel videos](/docs/api/rest/reference/https:/developers.zoom.us/docs/api/methods/#operation/ListChannelVideos) | `video_mgmt:read:list_channel_videos`, `video_mgmt:read:list_channel_videos:admin` |
| [Delete channel videos](/docs/api/rest/reference/https:/developers.zoom.us/docs/api/methods/#operation/DeleteChannelVideos) | `video_mgmt:delete:channel_videos`, `video_mgmt:delete:channel_videos:admin` |

### Files

| API Endpoint | Granular Scopes |
|--------------|-----------------|
| [Upload file for video management](/docs/api/rest/reference/https:/developers.zoom.us/docs/api/methods/#operation/uploadVODtFile) | `video_mgmt:write:file`, `video_mgmt:write:file:admin` |

## Zoom Virtual Agent


### Knowledge Management

| API Endpoint | Granular Scopes |
|--------------|-----------------|
| [Get articles](/docs/api/rest/reference/virtual-agent/methods/#operation/GetArticles) | `zva:read:list_km_articles`, `zva:read:list_km_articles:admin` |
| [Get sync](/docs/api/rest/reference/virtual-agent/methods/#operation/GetSync) | `zva:read:km_kb:admin` |
| [Get article](/docs/api/rest/reference/virtual-agent/methods/#operation/GetArticle) | `zva:read:km_article`, `zva:read:km_article:admin` |
| [Delete article](/docs/api/rest/reference/virtual-agent/methods/#operation/DeleteArticle) | `zva:delete:km_article`, `zva:delete:km_article:admin` |
| [Create sync request](/docs/api/rest/reference/virtual-agent/methods/#operation/CreateSyncRequest) | `zva:update:km_kb:admin` |
| [Update article](/docs/api/rest/reference/virtual-agent/methods/#operation/UpdateArticle) | `zva:update:km_article`, `zva:update:km_article:admin` |
| [Create article](/docs/api/rest/reference/virtual-agent/methods/#operation/CreateArticle) | `zva:write:km_article`, `zva:write:km_article:admin` |
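
The two sync operations list only an `:admin` scope, while the article operations also list an unsuffixed one. The sketch below flags operations that have no unsuffixed scope. `KM_SCOPES` and `elevated_only` are hypothetical names.

```python
from typing import Dict, List

# Operation IDs and scopes copied from four rows of the table.
KM_SCOPES = {
    "GetArticle": ["zva:read:km_article", "zva:read:km_article:admin"],
    "CreateArticle": ["zva:write:km_article", "zva:write:km_article:admin"],
    "GetSync": ["zva:read:km_kb:admin"],
    "CreateSyncRequest": ["zva:update:km_kb:admin"],
}


def elevated_only(table: Dict[str, List[str]]) -> List[str]:
    """Return operations whose every scope ends in :admin or :master."""
    return sorted(
        operation
        for operation, scopes in table.items()
        if all(scope.endswith((":admin", ":master")) for scope in scopes)
    )


print(elevated_only(KM_SCOPES))  # ['CreateSyncRequest', 'GetSync']
```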

### Report

| API Endpoint | Granular Scopes |
|--------------|-----------------|
| [Get ZVA engagements](/docs/api/rest/reference/virtual-agent/methods/#operation/GetZVAEngagements) | `zva:read:list_engagements:admin` |
| [Get ZVA query details](/docs/api/rest/reference/virtual-agent/methods/#operation/GetZVAQueryDetails) | `zva:read:list_queries:admin` |
| [Get ZVA surveys](/docs/api/rest/reference/virtual-agent/methods/#operation/GetZVASurveys) | `zva:read:list_surveys:admin` |
| [Get ZVA variable details](/docs/api/rest/reference/virtual-agent/methods/#operation/GetZVAengagementvariabledetails) | `zva:read:list_variables:admin` |
| [Get ZVA transcripts](/docs/api/rest/reference/virtual-agent/methods/#operation/GetZVATranscripts) | `zva:read:list_transcripts:admin` |