# OAuth Error Messages

> Source: https://developers.zoom.us/docs/integrations/oauth/

This table lists OAuth error messages, possible causes, and recommended mitigations.

| Error Code | Error Message | Description | Guidance |
|------------|---------------|-------------|----------|
| 4700 | *(empty)* | The cause can vary depending on the API. | Use the tracking ID to find additional information in the logs and contact Zoom for further assistance. |
| 4700 | Token cannot be empty. | The token is missing. | Verify that the token is present in the header and that its value is correct. |
| 4700 | Exception message | This is a catch-all for unexpected errors. | Report the error code to Zoom for further assistance. |
| 4702, 4704 | Invalid client. / Invalid client secret. | The client ID does not match the authenticated client, the client ID or client secret is entered incorrectly, or the related app doesn't exist. | Verify that the client ID and client secret in the header are correct. If they are, contact Zoom for further assistance. |
| 4705 | Grant type is not supported from token endpoint. | The grant type is not supported by the token endpoint. | Use a valid grant type against `https://zoom.us/oauth/token` (for example `authorization_code`, `refresh_token`, `account_credentials`, `client_credentials`, `urn:ietf:params:oauth:grant-type:device_code`). |
| 4706 | Client ID or client secret is missing. | The client ID or client secret is missing from the header or the request parameters. | Verify that the client ID and client secret are entered correctly in the header or request parameters. |
| 4706 | Missing grant type. | OAuth requires the grant type, and it is missing in the header. | Verify that the grant type is entered in the header. |
| 4709 | Redirect URI mismatch. | The `redirect_uri` is missing, null, or incorrect. | Verify that the `redirect_uri` is entered correctly. |
| 4711 | Refresh token invalid. | The token's scopes do not match the client's scopes. | Verify that the token's scopes match the client's scopes. |
| 4717 | The app has been disabled | The app has been disabled. | Contact Zoom support to enable the app. |
| 4724 | Exception error message. | The JWT passed in the header is invalid. | Verify that the JWT passed in the header is correctly signed and valid. |
| 4732 | Creating authorization code error. | The lookup service may be down. ELK logs usually show a `/lookup/v1/indexes POST 5005` Internal Server error. | Contact your DNS lookup service provider to verify the server status, or contact Zoom for further support. |
| 4733 | Code is expired | Authorization codes expire after 5 minutes. | Regenerate the authorization code. |
| 4734 | Invalid authorization code. | The authorization code is invalid. | Regenerate the authorization code. |
| 4735 | The owner of the token does not exist. | The user ID in the token's `uid` field doesn't exist. This might happen if the refresh token was issued for a user who has since been removed from the account. | Verify that the token's `uid` is valid and entered correctly. |
| 4737 | Can not find the authentication for the access token. | The refresh token isn't found in the DynamoDB table. | Contact Zoom and ask to reauthorize the app. |
| 4738 | The token is disabled by admin. | An admin turned off pre-approval for the related app for users under an account. | Contact Zoom for further support. |
| 4740 | The token ID is out of the token tolerance range. | The refresh token has been used more times than allowed. Tolerance errors occur with version 7 tokens; version 8 and later tokens do not use the tolerance mechanism. | Contact Zoom for assistance with reconfiguring the tolerance range. |
| 4741 | The token has been revoked. | This happens after multiple authorizations: only the most recently issued token is valid, and earlier ones are invalidated. | Use the token from the most recent authorization. |
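
Several of these errors (4705, 4706, 4709) can be caught before a request leaves your app. The following is a minimal sketch, assuming the client credentials go in an HTTP Basic `Authorization` header and the other parameters go in a form-encoded body, as in standard OAuth 2.0. The `build_token_request` helper is hypothetical, and the grant type set is only the example list from the 4705 row, so it may not be exhaustive.

```python
import base64
from urllib.parse import urlencode
from urllib.request import Request

TOKEN_URL = "https://zoom.us/oauth/token"

# Assumption: the example grant types from the 4705 row; may not be exhaustive.
KNOWN_GRANTS = {
    "authorization_code",
    "refresh_token",
    "account_credentials",
    "client_credentials",
    "urn:ietf:params:oauth:grant-type:device_code",
}


def build_token_request(client_id, client_secret, grant_type, **params):
    """Hypothetical helper: validate inputs and build (but do not send) a token request."""
    if not client_id or not client_secret:
        raise ValueError("client ID or client secret is missing (see 4706)")
    if not grant_type:
        raise ValueError("grant type is missing (see 4706)")
    if grant_type not in KNOWN_GRANTS:
        raise ValueError(f"unrecognized grant type {grant_type!r} (see 4705)")
    if grant_type == "authorization_code" and not params.get("redirect_uri"):
        raise ValueError("redirect_uri is missing (see 4709)")

    # Assumption: credentials are sent as Basic base64(client_id:client_secret).
    raw = f"{client_id}:{client_secret}".encode("utf-8")
    credentials = base64.b64encode(raw).decode("ascii")
    # Assumption: grant_type and the other parameters go in a form-encoded body.
    body = urlencode({"grant_type": grant_type, **params}).encode("ascii")
    return Request(
        TOKEN_URL,
        data=body,
        method="POST",
        headers={
            "Authorization": f"Basic {credentials}",
            "Content-Type": "application/x-www-form-urlencoded",
        },
    )
```

These checks only catch missing or unrecognized values. A wrong client secret (4704) or a `redirect_uri` that differs from the app configuration (4709) still fails on the server.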
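
Errors 4733 and 4741 both depend on timing: a code older than 5 minutes has expired, and a token from an earlier authorization has been invalidated. This sketch shows one way to guard against both, assuming your app records a timestamp in seconds when it receives each code or token. `code_is_fresh` and `TokenStore` are hypothetical names, and the in-memory dictionary stands in for persistent storage.

```python
import threading

CODE_TTL_SECONDS = 5 * 60  # Authorization codes expire after 5 minutes (4733).


def code_is_fresh(received_at, now):
    """Hypothetical helper: True while the code is younger than 5 minutes."""
    return now - received_at < CODE_TTL_SECONDS


class TokenStore:
    """Hypothetical in-memory store that keeps only the newest token per user (4741)."""

    def __init__(self):
        self._tokens = {}  # uid -> (received_at, token)
        self._lock = threading.Lock()

    def save(self, uid, token, received_at):
        """Store the token unless a newer one is already held; return True if stored."""
        with self._lock:  # Make the compare-and-write step atomic across threads.
            current = self._tokens.get(uid)
            if current is not None and current[0] > received_at:
                return False
            self._tokens[uid] = (received_at, token)
            return True

    def latest(self, uid):
        """Return the newest token for uid, or None if there is none."""
        with self._lock:
            entry = self._tokens.get(uid)
            return entry[1] if entry else None
```

Your app receives a code slightly after Zoom issues it, so a code near the 5-minute boundary may pass this check and still be rejected. Exchanging the code immediately avoids that window.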

## Common Issues Quick Reference

| Symptom | Check |
|---------|-------|
| Empty error (4700) | Check tracking ID in logs |
| Invalid client (4702/4704) | Verify Client ID and Client Secret |
| Grant type error (4705) | Use: `refresh_token`, `authorization_code`, `device_auth`, `account_credentials` |
| Missing credentials (4706) | Ensure the Client ID and Client Secret are in the header or request params |
| Redirect mismatch (4709) | Verify `redirect_uri` matches the app configuration |
| Token scope mismatch (4711) | Compare the token's scopes with the client's scopes |
| Code expired (4733) | Regenerate the authorization code; codes expire after 5 minutes |
| Invalid code (4734) | Regenerate authorization code |
| Token revoked (4741) | Use the token from the latest authorization |
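
The scope check for 4711 amounts to a set difference in each direction. A minimal sketch, assuming both scope lists are available as space-delimited strings (the OAuth 2.0 `scope` format); the `scope_diff` helper and the scope values are hypothetical placeholders.

```python
def scope_diff(token_scopes, client_scopes):
    """Hypothetical helper: return (only_in_token, only_in_client) as sorted lists."""
    # Assumption: scopes are space-delimited strings, as in OAuth 2.0.
    token_set = set(token_scopes.split())
    client_set = set(client_scopes.split())
    return sorted(token_set - client_set), sorted(client_set - token_set)


# Placeholder scope names, for illustration only.
only_in_token, only_in_client = scope_diff("scope_a scope_b", "scope_b scope_c")
print("Only in token:", only_in_token)
print("Only in client:", only_in_client)
```

Two empty lists mean the scopes match; any entry in either list identifies the mismatch to investigate.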
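
The guidance for each error code can be grouped into a few next steps for an error handler. The sketch below assumes you have already extracted the numeric code and message from the error response. The `Action` categories and the `triage` function are hypothetical groupings, not part of any Zoom API.

```python
from enum import Enum


class Action(Enum):
    """Hypothetical grouping of the recommended mitigations."""
    CHECK_REQUEST = "check credentials, parameters, scopes, or token contents"
    NEW_AUTH_CODE = "regenerate the authorization code"
    USE_LATEST_TOKEN = "use the token from the latest authorization"
    CONTACT_ZOOM = "contact Zoom support"


ACTIONS = {
    **dict.fromkeys(
        (4702, 4704, 4705, 4706, 4709, 4711, 4724, 4735), Action.CHECK_REQUEST
    ),
    **dict.fromkeys((4733, 4734), Action.NEW_AUTH_CODE),
    4741: Action.USE_LATEST_TOKEN,
}


def triage(code, message=""):
    """Hypothetical helper: map an error code and message to a next step."""
    if code == 4700:
        # 4700 has several meanings; only the empty-token case is fixable locally.
        if message.startswith("Token cannot be empty"):
            return Action.CHECK_REQUEST
        return Action.CONTACT_ZOOM
    # Remaining codes (4717, 4732, 4737, 4738, 4740, or unknown) go to support.
    return ACTIONS.get(code, Action.CONTACT_ZOOM)
```

Matching on message text is brittle, so this sketch uses it only for 4700, where the code alone does not identify the cause.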
