# Common Errors

Common OAuth error codes fall in the range 4700-4741.

See [../references/oauth-errors.md](../references/oauth-errors.md) for the complete error reference, including details on specific errors.

## High-Frequency Endpoint Mistake

- Use `https://zoom.us/oauth/authorize` for user consent.
- Use `https://zoom.us/oauth/token` for token exchange.
- If token calls return HTML or 404, check that you are not calling `/oauth/token`.
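
The endpoint rules above can be sketched as follows. This is a minimal sketch, assuming the standard OAuth 2.0 authorization code flow (RFC 6749) with HTTP Basic client authentication. The two URLs come from this page; the parameter names are the generic OAuth 2.0 ones, and all function names are hypothetical. No network call is made.

```python
import base64
from typing import Optional
from urllib.parse import urlencode, urlsplit
from urllib.request import Request

AUTHORIZE_URL = "https://zoom.us/oauth/authorize"  # user consent
TOKEN_URL = "https://zoom.us/oauth/token"  # token exchange


def build_authorize_url(client_id: str, redirect_uri: str, state: str) -> str:
    """Hypothetical helper: URL to send the user's browser to for consent."""
    # Assumption: generic OAuth 2.0 parameter names from RFC 6749.
    query = urlencode({
        "response_type": "code",
        "client_id": client_id,
        "redirect_uri": redirect_uri,
        "state": state,
    })
    return f"{AUTHORIZE_URL}?{query}"


def build_token_request(client_id: str, client_secret: str,
                        code: str, redirect_uri: str) -> Request:
    """Hypothetical helper: build (but do not send) the token exchange POST."""
    # Assumption: the client authenticates with HTTP Basic credentials.
    credentials = base64.b64encode(f"{client_id}:{client_secret}".encode()).decode()
    body = urlencode({
        "grant_type": "authorization_code",
        "code": code,
        "redirect_uri": redirect_uri,
    }).encode()
    # The absolute TOKEN_URL is used so no client base URL can change the host.
    return Request(TOKEN_URL, data=body, method="POST", headers={
        "Authorization": f"Basic {credentials}",
        "Content-Type": "application/x-www-form-urlencoded",
    })


def diagnose_token_response(url: str, status: int, content_type: str) -> Optional[str]:
    """Hypothetical helper: return a hint when a token call gets HTML or a 404."""
    if status != 404 and "text/html" not in content_type.lower():
        return None  # not the endpoint-mistake symptom
    parts = urlsplit(url)
    called = f"{parts.scheme}://{parts.netloc}{parts.path}"  # drop any query string
    if called != TOKEN_URL:
        return f"wrong endpoint: called {called}, expected {TOKEN_URL}"
    return "endpoint is correct: look for another cause"


# Hypothetical host: a relative path resolved against your own app's base URL.
print(diagnose_token_response("https://app.example.com/oauth/token", 404, "text/html"))
```

Logging the final resolved URL of a failing token call and passing it through a check like this separates a misrouted request from a genuine OAuth error.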
