# Redirect URI Issues

See [../references/oauth-errors.md](../references/oauth-errors.md) for the complete error reference.

Common OAuth error codes fall in the range 4700-4741.

For details on a specific code, look it up in the error reference linked above.
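
As a first triage step, you can check whether a code falls in the 4700-4741 range before looking it up. This is a minimal sketch, assuming the range is inclusive and that you have already extracted the code as an integer or numeric string. The helper name `is_common_oauth_error` is hypothetical and not part of any Zoom SDK.

```python
from typing import Union

# Range of common OAuth error codes (assumption: both ends are inclusive).
OAUTH_CODE_MIN = 4700
OAUTH_CODE_MAX = 4741


def is_common_oauth_error(code: Union[int, str, None]) -> bool:
    """Hypothetical helper: True if `code` lies in the 4700-4741 range."""
    try:
        # Assumption: the code arrives as an int or a numeric string.
        value = int(code)
    except (TypeError, ValueError):
        # Missing or non-numeric values cannot be matched against the range.
        return False
    return OAUTH_CODE_MIN <= value <= OAUTH_CODE_MAX


print(is_common_oauth_error("4700"))  # True
print(is_common_oauth_error(4742))    # False
```

A `True` result only means the code is in range. It does not confirm that the redirect URI is the cause, so check the matching entry in the error reference.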
