# Scope Issues

See [../references/oauth-errors.md](../references/oauth-errors.md) for the complete error reference.

Common OAuth error codes fall in the range 4700-4741.

To find out what a specific code means, look it up in the error reference linked above.
