# Token Issues

See [../references/oauth-errors.md](../references/oauth-errors.md) for the complete error reference.

Common OAuth error codes fall in the range 4700-4741.

For details on a specific code, look it up in the error reference linked above.
