# Zoom Phone 5-Minute Preflight Runbook

Run these checks before starting deep debugging.

## 1) Confirm Product Prerequisites

- Zoom Phone licenses are assigned to the target users.
- Admin access to Phone settings is available.
- If SMS is required, 10DLC/SMS setup is complete.

## 2) Confirm App and OAuth

- App type: General OAuth app for user/admin flows.
- Redirect URI and allow list entries exactly match the currently deployed URLs.
- Required Phone scopes are added.
- App is reinstalled or re-authorized after scope changes, so new tokens carry the added scopes.
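
The redirect and scope checks above can be scripted. This is a minimal sketch, assuming the granted scopes are available as a space-delimited string (the standard OAuth 2.0 `scope` format). The helper names, scope names, and URL are hypothetical placeholders, not real Zoom values.

```typescript
// Hypothetical helper: lists required scopes that the token was not granted.
// Assumption: `granted` is a space-delimited OAuth 2.0 scope string.
function missingScopes(granted: string, required: string[]): string[] {
  const have = new Set(granted.split(/\s+/).filter(Boolean));
  return required.filter((scope) => !have.has(scope));
}

// Hypothetical helper: strict string match, so a trailing slash or an
// http/https difference counts as a mismatch.
function redirectAllowed(uri: string, allowList: string[]): boolean {
  return allowList.includes(uri);
}

// Placeholder scope names and URL; substitute your app's values.
const gaps = missingScopes("example:read", ["example:read", "example:write"]);
const redirectOk = redirectAllowed("https://app.example.com/cb", [
  "https://app.example.com/cb",
]);
console.log({ gaps, redirectOk });
```

A non-empty `gaps` list after a scope change usually means the token predates the change and the app needs re-authorization.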

## 3) Confirm Integration Surface

- Smart Embed: the iframe/script loads and the host domain is on the approved list.
- API/Webhook: the access token is valid and the webhook endpoint is reachable.
- URI launch: the link uses a supported scheme and the Zoom client is signed in.
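
For the webhook check, a reachable endpoint also has to answer Zoom's URL validation challenge. This is a minimal Node.js sketch, assuming the `endpoint.url_validation` event, the `plainToken`/`encryptedToken` fields, and an HMAC-SHA256 hex digest keyed with the secret token; confirm these against the current Zoom webhook docs. The function and type names are hypothetical.

```typescript
import { createHmac } from "node:crypto";

// Assumed shape of the parsed webhook body (only the fields used here).
interface WebhookBody {
  event: string;
  payload?: { plainToken?: string };
}

// Hypothetical helper: builds the JSON reply for a validation challenge,
// or returns null when the request is a regular event.
function urlValidationResponse(
  body: WebhookBody,
  secretToken: string,
): { plainToken: string; encryptedToken: string } | null {
  const plainToken = body.payload?.plainToken;
  // Assumption: challenge event name and field names as stated above.
  if (body.event !== "endpoint.url_validation" || !plainToken) {
    return null;
  }
  const encryptedToken = createHmac("sha256", secretToken)
    .update(plainToken)
    .digest("hex");
  return { plainToken, encryptedToken };
}
```

When the result is non-null, send it back as the JSON response body with status 200; otherwise continue to normal event handling.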

## 4) Confirm Event/Data Correlation

- Persist `call_id` to correlate real-time events.
- Persist `call_history_uuid` and `call_element_id` for post-call lookup.
- Keep event handlers idempotent so duplicate deliveries are processed only once.
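
One way to combine these three rules is sketched here. It assumes events are already flattened into a hypothetical `PhoneEvent` shape and that `event` + `call_id` + `event_ts` (plus `call_element_id` when present) identifies a delivery; both the shape and the dedupe key are assumptions to verify against real payloads.

```typescript
// Hypothetical flattened event; real payloads may nest these fields.
interface PhoneEvent {
  event: string;
  event_ts: number; // assumed event timestamp field
  call_id: string;
  call_history_uuid?: string;
  call_element_id?: string;
}

interface CallRecord {
  historyUuid?: string;
  elementIds: Set<string>;
}

// Hypothetical in-memory store keyed by call_id.
class CallCorrelator {
  private seen = new Set<string>();
  readonly calls = new Map<string, CallRecord>();

  // Returns false when the event is a duplicate and was skipped.
  handle(e: PhoneEvent): boolean {
    // Assumed dedupe key; prefer a delivery ID if your payloads provide one.
    const key = [e.event, e.call_id, e.event_ts, e.call_element_id ?? ""].join("|");
    if (this.seen.has(key)) {
      return false;
    }
    this.seen.add(key);

    const record = this.calls.get(e.call_id) ?? { elementIds: new Set<string>() };
    // Keep post-call identifiers as soon as any event carries them.
    if (e.call_history_uuid) record.historyUuid = e.call_history_uuid;
    if (e.call_element_id) record.elementIds.add(e.call_element_id);
    this.calls.set(e.call_id, record);
    return true;
  }
}
```

The in-memory sets only illustrate the logic. A production service would back them with durable storage (for example, a unique constraint on the dedupe key) so restarts and multiple instances do not reprocess events.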

## 5) Confirm Migration Posture

- Do not build new features on legacy v1 call logs.
- Webhook consumers handle `call_element` event names and fields.
- A field-mapping adapter normalizes old and new payload shapes.
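
A field-mapping adapter can be as small as an alias table. In this sketch, the `legacy_*` keys are hypothetical stand-ins for whatever your old payloads use, and the internal names (`callId`, `historyUuid`, `elementId`) are illustrative.

```typescript
type Payload = Record<string, unknown>;

// Internal name -> source keys, newest first.
// The legacy_* keys are hypothetical; replace them with real legacy names.
const FIELD_ALIASES: Record<string, string[]> = {
  callId: ["call_id"],
  historyUuid: ["call_history_uuid", "legacy_history_id"],
  elementId: ["call_element_id", "legacy_element_id"],
};

// Hypothetical adapter: picks the first alias present for each internal field
// and reports fields with no match instead of silently dropping them.
function normalize(raw: Payload): { fields: Payload; missing: string[] } {
  const fields: Payload = {};
  const missing: string[] = [];
  for (const [target, aliases] of Object.entries(FIELD_ALIASES)) {
    const source = aliases.find((key) => raw[key] !== undefined && raw[key] !== null);
    if (source === undefined) {
      missing.push(target);
    } else {
      fields[target] = raw[source];
    }
  }
  return { fields, missing };
}
```

Logging `missing` makes a payload change visible at the adapter rather than as a failure further down the pipeline.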

## 6) Confirm Security Controls

- Smart Embed `postMessage` handlers accept messages only from the trusted origin.
- Webhook signatures are validated with the secret token.
- OAuth secrets are stored and used server-side only.
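
Signature validation might look like this minimal Node.js sketch. It assumes the `x-zm-signature` and `x-zm-request-timestamp` headers, a `v0:{timestamp}:{body}` message signed with HMAC-SHA256, and a timestamp in seconds; verify these against the current Zoom webhook docs. The function names and the 300-second window are hypothetical choices.

```typescript
import { createHmac, timingSafeEqual } from "node:crypto";

// Assumed format: "v0=" + hex HMAC-SHA256 of "v0:{timestamp}:{rawBody}".
function expectedSignature(secret: string, timestamp: string, rawBody: string): string {
  const digest = createHmac("sha256", secret)
    .update(`v0:${timestamp}:${rawBody}`)
    .digest("hex");
  return `v0=${digest}`;
}

// Hypothetical helper: true only for a fresh request with a matching signature.
function verifyWebhook(
  secret: string,
  timestamp: string, // assumed x-zm-request-timestamp header, in seconds
  rawBody: string,
  signature: string, // assumed x-zm-signature header
  nowSeconds: number = Math.floor(Date.now() / 1000),
  maxAgeSeconds: number = 300, // illustrative replay window
): boolean {
  // Rejects stale timestamps; a non-numeric value yields NaN and also fails.
  if (!(Math.abs(nowSeconds - Number(timestamp)) <= maxAgeSeconds)) {
    return false;
  }
  const expected = Buffer.from(expectedSignature(secret, timestamp, rawBody));
  const received = Buffer.from(signature);
  // timingSafeEqual throws on length mismatch, so check the length first.
  return expected.length === received.length && timingSafeEqual(expected, received);
}
```

Pass the body exactly as received: parsing and re-serializing JSON can change whitespace or escaping and break the match.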

## 7) Fast Decision Tree

- Smart Embed iframe is visible but no events arrive -> missing init sequence or incorrect origin filtering.
- OAuth succeeds but API calls fail with 401/403 -> scope mismatch or stale authorization.
- Data pipeline breaks after an endpoint/event upgrade -> missing v2/v3 field mapping.
- URI click does nothing -> unsupported platform, unsupported client state, or wrong scheme.
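
For the Smart Embed branch, recording rejected origins helps separate the two likely causes. This is a rough sketch: `createEmbedMonitor`, its return labels, and the example origin are hypothetical, and the trusted origin must come from your Smart Embed iframe URL.

```typescript
// Minimal subset of the browser MessageEvent used here.
interface EmbedMessage {
  origin: string;
  data: unknown;
}

// Hypothetical monitor: forwards trusted messages and tracks rejected origins.
function createEmbedMonitor(trustedOrigin: string, onEvent: (data: unknown) => void) {
  let accepted = 0;
  const rejectedOrigins = new Set<string>();

  const listener = (msg: EmbedMessage): void => {
    // Exact match only; substring checks can accept look-alike domains.
    if (msg.origin !== trustedOrigin) {
      rejectedOrigins.add(msg.origin);
      return;
    }
    accepted += 1;
    onEvent(msg.data);
  };

  // Nothing received points at init; only rejected messages point at the filter.
  const diagnose = (): "ok" | "check-origin-filter" | "check-init-sequence" => {
    if (accepted > 0) return "ok";
    return rejectedOrigins.size > 0 ? "check-origin-filter" : "check-init-sequence";
  };

  return { listener, diagnose, rejectedOrigins };
}

// Placeholder origin; replace it with the origin of your Smart Embed iframe.
const monitor = createEmbedMonitor("https://embed.example.com", (data) => console.log(data));
```

In the browser, register it with `window.addEventListener("message", monitor.listener)`. Other frames and extensions can also post messages, so inspect `rejectedOrigins` before changing the filter.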
