---
name: build-zoom-phone-integration
description: "Reference skill for Zoom Phone. Use after routing to a phone workflow when implementing OAuth, Phone APIs, webhooks, Smart Embed events, URI schemes, CRM or CTI dialers, or call handling automation."
triggers:
  - "zoom phone"
  - "phone smart embed"
  - "zoom phone api"
  - "zoom phone webhook"
  - "call history"
  - "call handling"
  - "zoomphonecall"
  - "zoomphonesms"
  - "phone crm integration"
  - "call element"
---

# /build-zoom-phone-integration

Background reference and implementation guidance for Zoom Phone integrations across API, webhook/event, Smart Embed, and URI-launch workflows.

Official docs:
- Zoom Phone docs: https://developers.zoom.us/docs/phone/
- CRM sample reference: https://github.com/zoom/CRM-Sample

## Routing Guardrail

- If the user needs embedded softphone behavior in a web app, use Smart Embed ([examples/smart-embed-postmessage-bridge.md](examples/smart-embed-postmessage-bridge.md)).
- If the user needs call records, analytics, or automation, use the Phone REST API and webhooks ([references/deprecations-and-migrations.md](references/deprecations-and-migrations.md)).
- If the user needs to launch a call or SMS from an external UI (click-to-dial), use URI schemes (`zoomphonecall://`, `zoomphonesms://`).
- If the user mixes Zoom Phone and Contact Center, chain with [../contact-center/SKILL.md](../contact-center/SKILL.md).

## Quick Links

Start here:
1. [concepts/architecture-and-lifecycle.md](concepts/architecture-and-lifecycle.md)
2. [scenarios/high-level-scenarios.md](scenarios/high-level-scenarios.md)
3. [references/deprecations-and-migrations.md](references/deprecations-and-migrations.md)
4. [references/forum-top-questions.md](references/forum-top-questions.md)
5. [references/smart-embed-event-contract.md](references/smart-embed-event-contract.md)
6. [references/call-handling-patterns.md](references/call-handling-patterns.md)
7. [references/environment-variables.md](references/environment-variables.md)
8. [references/crm-sample-validation.md](references/crm-sample-validation.md)
9. [troubleshooting/common-issues.md](troubleshooting/common-issues.md)
10. [RUNBOOK.md](RUNBOOK.md)
11. [examples/smart-embed-postmessage-bridge.md](examples/smart-embed-postmessage-bridge.md)
12. [examples/phone-api-service-pattern.md](examples/phone-api-service-pattern.md)
13. [references/source-map.md](references/source-map.md)

## Common Lifecycle Pattern

1. Provision account prerequisites (Zoom Phone license, admin setup, SMS readiness).
2. Create an OAuth app in Marketplace and add the required scopes.
3. Choose an integration surface:
   - Smart Embed (iframe + `postMessage`)
   - REST + webhooks
   - URI launch (`callto`, `tel`, `zoomphonecall`, `zoomphonesms`)
4. Capture real-time events (Smart Embed events and/or webhooks).
5. Persist call identifiers and correlate records (`call_id`, `call_history_uuid`, `call_element_id`).
6. Apply migration-safe data mapping (v1 -> v2 -> v3) and handle renamed fields.
7. Harden security (origin validation, webhook signature validation, least-privilege scopes).
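
Step 6 can be sketched as an ordered chain of rename tables, so a record from any version ends up with the newest field names. The helpers and the `*_start` field names below are hypothetical placeholders, not real Phone API fields; take the actual renames from the migration reference.

```typescript
type CallRecord = Record<string, unknown>;
type Renames = Record<string, string>; // old field name -> new field name

// Hypothetical helper: applies one version step without mutating the input.
function applyRenames(record: CallRecord, renames: Renames): CallRecord {
  const out: CallRecord = { ...record };
  for (const oldKey of Object.keys(renames)) {
    const newKey = renames[oldKey];
    if (oldKey === newKey || !(oldKey in out)) continue;
    // If both names are present, keep the value stored under the newer name.
    if (!(newKey in out)) out[newKey] = out[oldKey];
    delete out[oldKey];
  }
  return out;
}

// Hypothetical helper: runs the steps in order (v1 -> v2, then v2 -> v3).
function migrateRecord(record: CallRecord, steps: Renames[]): CallRecord {
  return steps.reduce<CallRecord>((acc, step) => applyRenames(acc, step), record);
}

// Placeholder field names for illustration only.
const MIGRATION_STEPS: Renames[] = [
  { v1_start: "v2_start" },
  { v2_start: "v3_start" },
];
```

Fields absent from the tables, such as `call_id`, pass through unchanged and stay available for the correlation in step 5.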

## High-Level Scenarios

- CRM softphone pane using Smart Embed with contact search/match callbacks.
- Click-to-call from an account or contact table via `zp-make-call`.
- Call disposition workflow using `zp-save-log-event` and a custom notes page.
- SMS engagement workflow with `zoomphonesms://` and `zp-sms-log-event`.
- Real-time operational board driven by `phone.*` webhook events.
- Call analytics migration from legacy call logs to call history/call elements.
- Admin automation of call-handling settings for users, auto receptionists, and call queues.

See [scenarios/high-level-scenarios.md](scenarios/high-level-scenarios.md) for details.
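
The Smart Embed scenarios share one pattern: post commands to the iframe with an explicit target origin, and ignore inbound messages from any other origin. This is a minimal sketch. The origin value, the `{ type, data }` envelope, and the `number` payload field are assumptions to check against the event contract; the function and type names are hypothetical.

```typescript
// Assumption: origin of the Smart Embed iframe. Verify against the Phone docs.
const EMBED_ORIGIN = "https://applications.zoom.us";

// Hypothetical type: the subset of the iframe's window that this sketch uses.
interface EmbedWindow {
  postMessage(message: unknown, targetOrigin: string): void;
}

type EmbedHandlers = Record<string, (data: unknown) => void>;

// Sends a click-to-call command. The payload shape is an assumption.
function makeCall(embed: EmbedWindow, phoneNumber: string): void {
  embed.postMessage({ type: "zp-make-call", data: { number: phoneNumber } }, EMBED_ORIGIN);
}

// Returns a message listener that reports whether it dispatched the event.
function createEmbedListener(handlers: EmbedHandlers) {
  return (event: { origin: string; data: unknown }): boolean => {
    // Drop messages that did not come from the embed's origin.
    if (event.origin !== EMBED_ORIGIN) return false;
    if (typeof event.data !== "object" || event.data === null) return false;
    const { type, data } = event.data as { type?: unknown; data?: unknown };
    // The own-property check avoids matching inherited keys such as "constructor".
    if (typeof type !== "string" || !Object.prototype.hasOwnProperty.call(handlers, type)) {
      return false;
    }
    handlers[type](data);
    return true;
  };
}
```

In the browser, pass the iframe's `contentWindow` to `makeCall` and register the listener with `window.addEventListener("message", ...)`, mapping events such as `zp-save-log-event` and `zp-sms-log-event` to handlers.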

## Chaining

- OAuth setup/token lifecycle: [../oauth/SKILL.md](../oauth/SKILL.md)
- Phone and account resources via REST: [../rest-api/SKILL.md](../rest-api/SKILL.md)
- Event delivery and signature validation: [../webhooks/SKILL.md](../webhooks/SKILL.md)
- Contact Center blended journey: [../contact-center/SKILL.md](../contact-center/SKILL.md)
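
As a rough picture of the signature validation that the webhooks skill covers, here is a Node.js sketch for checking `phone.*` deliveries. It assumes an HMAC-SHA256 over `v0:{timestamp}:{raw body}` keyed by the webhook secret token, hex-encoded and prefixed with `v0=`, with the values arriving in the `x-zm-request-timestamp` and `x-zm-signature` headers. Confirm the format in the webhooks skill; the function names are hypothetical.

```typescript
import { createHmac, timingSafeEqual } from "node:crypto";

// Assumption: signature is "v0=" + hex HMAC-SHA256 of "v0:{timestamp}:{raw body}".
function computeSignature(secretToken: string, timestamp: string, rawBody: string): string {
  const digest = createHmac("sha256", secretToken)
    .update(`v0:${timestamp}:${rawBody}`)
    .digest("hex");
  return `v0=${digest}`;
}

// Hypothetical helper: compares the received signature header with the expected value.
function isValidSignature(
  secretToken: string,
  timestamp: string,
  rawBody: string,
  received: string,
): boolean {
  const expected = Buffer.from(computeSignature(secretToken, timestamp, rawBody));
  const actual = Buffer.from(received);
  // timingSafeEqual throws on inputs of different lengths, so compare lengths first.
  return expected.length === actual.length && timingSafeEqual(expected, actual);
}
```

Hash the raw request body where possible, since re-serializing parsed JSON can change its bytes. This sketch does not reject stale timestamps, which a production handler should add to limit replay.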

## Environment Variables

- See [references/environment-variables.md](references/environment-variables.md) for standardized `.env` keys and where to find each value.
