# Zoom Phone Architecture and Lifecycle

## Architecture

```text
User/Agent UI
  |
  | (A) Smart Embed postMessage events
  v
Smart Embed Iframe (applications.zoom.us)
  |
  | event stream + call controls
  v
CRM Web App (event bridge + UI state)
  |
  | OAuth token on server only
  v
Backend API Layer
  |\
  | \-- Zoom Phone REST APIs (call history, call handling, contacts)
  |
  \---- Webhook endpoint (phone.* events)
```
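
The backend boundary in the diagram can be sketched as an allowlist that maps CRM routes to Zoom Phone REST paths and attaches the OAuth token on the server. This is a minimal sketch: the API base URL, the route and path strings, the webhook `event` field, and all helper names are assumptions to check against the current API reference.

```typescript
// Assumption: API base URL and upstream paths; verify against the current API reference.
const ZOOM_API_BASE = "https://api.zoom.us/v2";

// Hypothetical CRM routes mapped to the upstream paths the backend is willing to call.
const PROXIED_ROUTES = new Map<string, string>([
  ["/api/call-history", "/phone/call_history"],
]);

interface UpstreamRequest {
  url: string;
  headers: Record<string, string>;
}

// Hypothetical helper: builds the server-side request for an allowlisted route.
// The token is read only after the route is accepted and is never sent to the browser.
function buildUpstreamRequest(
  route: string,
  getAccessToken: () => string,
): UpstreamRequest | null {
  const upstreamPath = PROXIED_ROUTES.get(route);
  if (upstreamPath === undefined) {
    return null;
  }
  return {
    url: ZOOM_API_BASE + upstreamPath,
    headers: { Authorization: `Bearer ${getAccessToken()}` },
  };
}

// Assumption: webhook bodies carry the event name in a top-level `event` string.
function isPhoneWebhook(body: unknown): boolean {
  if (typeof body !== "object" || body === null) {
    return false;
  }
  const eventName = (body as { event?: unknown }).event;
  return typeof eventName === "string" && eventName.startsWith("phone.");
}
```

An allowlist keeps the CRM web app from using the backend as an open proxy for every scope the token grants. The sketch omits webhook signature verification, which should run before `isPhoneWebhook`.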

## Lifecycle Workflow

1. Provision:
   - Confirm the account has Zoom Phone enabled, plus SMS if the integration uses it.

2. Authorize:
   - Install the OAuth app with the scopes required for the Phone operations it performs.

3. Initialize UI:
   - Load the Smart Embed iframe/script.
   - Wait for `onZoomPhoneIframeApiReady`.
   - Send `zp-init-config` and register event handlers.

4. Engage:
   - Start calls with `zp-make-call` and SMS with `zp-input-sms`.
   - Receive events (`zp-call-*`, `zp-sms-log-event`, and optional AI/contact/notes events).

5. Persist:
   - Save event snapshots keyed by `callId`.
   - Reconcile snapshots against call history/call element records after the call completes.

6. Post-call:
   - Save call notes/disposition and, when available, recording/voicemail links.

7. Operate:
   - Track deprecations and update endpoint/event mappings accordingly.
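
The Initialize UI and Engage steps can be sketched as a small event bridge that holds outbound commands until the iframe is ready and filters inbound messages by origin. The `{ type, data }` envelope and the `https://` form of the origin are assumptions, and `SmartEmbedBridge` is a hypothetical class, not part of the Smart Embed API.

```typescript
// Assumption: the iframe host from the diagram, served over HTTPS.
const EMBED_ORIGIN = "https://applications.zoom.us";

// Assumption: messages use a `{ type, data }` envelope in both directions.
interface EmbedMessage {
  type: string;
  data?: unknown;
}

// The subset of the iframe's contentWindow that the bridge needs.
interface PostTarget {
  postMessage(message: EmbedMessage, targetOrigin: string): void;
}

// Hypothetical bridge between the CRM web app and the Smart Embed iframe.
class SmartEmbedBridge {
  private ready = false;
  private readonly pending: EmbedMessage[] = [];
  private readonly frame: PostTarget;
  private readonly onEvent: (message: EmbedMessage) => void;

  constructor(frame: PostTarget, onEvent: (message: EmbedMessage) => void) {
    this.frame = frame;
    this.onEvent = onEvent;
  }

  // Call from `onZoomPhoneIframeApiReady`: sends the config first, then queued commands.
  handleReady(config: unknown): void {
    this.ready = true;
    this.send({ type: "zp-init-config", data: config });
    this.pending.splice(0).forEach((message) => this.send(message));
  }

  // Posts commands such as `zp-make-call`, or queues them until the iframe is ready.
  send(message: EmbedMessage): void {
    if (this.ready) {
      this.frame.postMessage(message, EMBED_ORIGIN);
    } else {
      this.pending.push(message);
    }
  }

  // Call from the window `message` listener: forwards only `zp-*` events from the iframe origin.
  handleMessage(incoming: { origin: string; data: unknown }): void {
    if (incoming.origin !== EMBED_ORIGIN) {
      return;
    }
    const message = incoming.data as Partial<EmbedMessage> | null;
    if (message && typeof message.type === "string" && message.type.startsWith("zp-")) {
      this.onEvent({ type: message.type, data: message.data });
    }
  }
}
```

Queuing preserves the order the workflow expects: a click-to-call that fires during page load is still delivered after `zp-init-config`.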
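
The Persist step can be sketched as a store keyed by `callId` that links completed calls to their history records. The in-memory `Map` stands in for a database, and the completion event name, the `HistoryRecord` fields, and the `CallStore` class are assumptions for illustration.

```typescript
// Assumption: the `zp-call-*` event that marks the end of a call.
const COMPLETION_EVENT = "zp-call-ended-event";

interface CallSnapshot {
  callId: string;
  events: string[];
  completed: boolean;
  historyId?: string;
}

// Assumption: history records, after normalization, expose an id and the matching callId.
interface HistoryRecord {
  id: string;
  callId: string;
}

// Hypothetical store; the Map stands in for durable storage.
class CallStore {
  private readonly snapshots = new Map<string, CallSnapshot>();

  // Appends an event to the snapshot for this call, creating the snapshot on first sight.
  record(callId: string, eventType: string): void {
    const snapshot = this.snapshots.get(callId) ?? { callId, events: [], completed: false };
    snapshot.events.push(eventType);
    if (eventType === COMPLETION_EVENT) {
      snapshot.completed = true;
    }
    this.snapshots.set(callId, snapshot);
  }

  // Links completed, unlinked calls to history records and returns the callIds still unmatched.
  reconcile(records: HistoryRecord[]): string[] {
    const byCallId = new Map(records.map((r) => [r.callId, r] as const));
    const unmatched: string[] = [];
    this.snapshots.forEach((snapshot) => {
      if (!snapshot.completed || snapshot.historyId !== undefined) {
        return;
      }
      const match = byCallId.get(snapshot.callId);
      if (match) {
        snapshot.historyId = match.id;
      } else {
        unmatched.push(snapshot.callId);
      }
    });
    return unmatched;
  }

  get(callId: string): CallSnapshot | undefined {
    return this.snapshots.get(callId);
  }
}
```

Returning the unmatched IDs lets the caller retry later in case a history record is not yet available when the call ends. Already linked calls are skipped, so `reconcile` is safe to run repeatedly.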

## Version Drift Strategy

- Normalize inbound payloads in one adapter layer.
- Keep endpoint constants centralized by version target.
- Gate the use of optional payload fields behind feature flags.
- Keep webhook and Smart Embed event handlers tolerant of added fields and new enum values.
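
Three of these rules (normalization, centralized endpoints, and tolerant handlers) can be combined in one adapter module. In this minimal sketch, the version labels `legacy` and `current` are the example's own names.

```typescript
// Each path is defined in exactly one place.
const ENDPOINTS = {
  legacy: { calls: "/phone/call_logs" },
  current: { calls: "/phone/call_history" },
} as const;

type Direction = "inbound" | "outbound" | "unknown";

interface NormalizedCallEvent {
  source: "webhook" | "embed";
  eventType: string;
  callId: string;
  direction: Direction;
}

const asRecord = (value: unknown): Record<string, unknown> =>
  typeof value === "object" && value !== null ? (value as Record<string, unknown>) : {};

const asString = (value: unknown): string | undefined =>
  typeof value === "string" ? value : undefined;

// Unrecognized enum values map to "unknown" instead of throwing.
const toDirection = (value: unknown): Direction =>
  value === "inbound" || value === "outbound" ? value : "unknown";

// Webhooks look like `{ event, payload: { object } }` and
// Smart Embed messages look like `{ type, data }`.
function normalize(input: unknown): NormalizedCallEvent | null {
  const message = asRecord(input);
  const isWebhook = typeof message.event === "string";
  const body = isWebhook ? asRecord(asRecord(message.payload).object) : asRecord(message.data);

  const eventType = asString(isWebhook ? message.event : message.type);
  const callId = asString(body.callId) ?? asString(body.call_id);
  if (!eventType || !callId) {
    return null;
  }

  // Only known fields are copied, so newly added fields are ignored.
  const result: NormalizedCallEvent = {
    source: isWebhook ? "webhook" : "embed",
    eventType,
    callId,
    direction: toDirection(body.direction),
  };
  return result;
}
```

Downstream code depends only on `NormalizedCallEvent` and `ENDPOINTS`, so a renamed field or retired endpoint is a change to this module alone.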
