# Phone API Service Pattern (Migration-Safe)

## Pattern goals

- Restrict OAuth access token use to server-side code.
- Support the current call history and call element model.
- Stay compatible with legacy payload fields during migration.

## Service example

```javascript
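// Server-side only: `accessToken` must never reach the browser.
// Makes a single request for the `from`/`to` range; pagination is not handled here.
export async function getCallHistory(accessToken, from, to) {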
  const qs = new URLSearchParams({ from, to }).toString();
  const res = await fetch(`https://api.zoom.us/v2/phone/call_history?${qs}`, {
    headers: { Authorization: `Bearer ${accessToken}` },
  });
  if (!res.ok) throw new Error(`call_history failed: ${res.status}`);

  const data = await res.json();

  // Normalize v2/v3 style for downstream code.
  return (data.call_history || data.call_logs || []).map((row) => ({
    callHistoryUuid: row.call_history_uuid || row.id,
    callId: row.call_id,
    raw: row,
  }));
}

export async function getCallElement(accessToken, callElementId) {
  const res = await fetch(`https://api.zoom.us/v2/phone/call_element/${callElementId}`, {
    headers: { Authorization: `Bearer ${accessToken}` },
  });
  if (!res.ok) throw new Error(`call_element failed: ${res.status}`);
  return res.json();
}
```
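
One way to keep the token in server code is to wrap `getCallHistory` in a request handler that obtains the token itself and returns only normalized fields. This is a minimal, framework-agnostic sketch: `createCallHistoryHandler`, `getAccessToken`, the `{ status, body }` return shape, and the status codes are hypothetical choices, not part of the Zoom API.

```javascript
// Hypothetical factory. `getAccessToken` is an assumed server-side token provider;
// `getCallHistory` has the signature (accessToken, from, to).
function createCallHistoryHandler({ getAccessToken, getCallHistory }) {
  return async function handle({ from, to }) {
    if (!from || !to) {
      return { status: 400, body: { error: 'from and to are required' } };
    }

    try {
      // The token is only held in this scope and is never put in the response.
      const accessToken = await getAccessToken();
      const rows = await getCallHistory(accessToken, from, to);

      // Drop `raw` so clients depend only on the normalized fields.
      const body = rows.map(({ callHistoryUuid, callId }) => ({ callHistoryUuid, callId }));
      return { status: 200, body };
    } catch (err) {
      // Log the failure on the server and send the client a generic error.
      console.error(`call history request failed: ${err.message}`);
      return { status: 502, body: { error: 'upstream request failed' } };
    }
  };
}
```

Injecting both dependencies lets the handler be tested with stubs, and omitting `raw` keeps legacy field names from leaking into client code.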

## Operational notes

- Log explicitly whenever a response contains a legacy fallback field (`call_logs`, `call_path`).
- Remove the fallback path once migration is complete and those log entries stop appearing.
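
The fallback logging could be centralized in one helper, as in this minimal sketch. The helper names and log message are hypothetical.

```javascript
// Hypothetical helper: returns the current field if present, otherwise the
// legacy field (logging that fallback), otherwise undefined.
function pickField(payload, currentKey, legacyKey, log = console.warn) {
  if (payload[currentKey] != null) return payload[currentKey];
  if (payload[legacyKey] != null) {
    log(`phone-api fallback: used ${legacyKey} instead of ${currentKey}`);
    return payload[legacyKey];
  }
  return undefined;
}

// Call history rows: `call_history` (current) or `call_logs` (legacy).
function readHistoryRows(data, log) {
  return pickField(data, 'call_history', 'call_logs', log) ?? [];
}
```

Routing every fallback through one function gives a single log prefix to search for and a single place to delete after migration.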
