# Smart Embed postMessage Bridge Pattern

## Why this pattern

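Smart Embed exchanges both events and control commands with the host page through `window.postMessage`. Reliability depends on two things: sending messages in a strict initialization order, and validating the origin of every incoming message.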
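
A minimal sketch of the origin check, to show why it should be an exact comparison. `isTrustedMessage` and the sample events are hypothetical.

```javascript
// Hypothetical helper: decide whether a `message` event should be processed.
function isTrustedMessage(event, expectedOrigin) {
  // Exact match only: a prefix check would accept look-alike hosts.
  if (event.origin !== expectedOrigin) return false;
  // Require a string `type` before dispatching.
  return typeof event.data?.type === 'string';
}

// Usage with plain objects standing in for MessageEvent.
const trustedOrigin = 'https://applications.zoom.us';
const data = { type: 'zp-call-ringing-event' };

const genuine = isTrustedMessage(
  { origin: trustedOrigin, data },
  trustedOrigin,
); // true

const lookAlike = isTrustedMessage(
  { origin: 'https://applications.zoom.us.example.com', data },
  trustedOrigin,
); // false
```

The look-alike origin would pass `startsWith(trustedOrigin)`, which is why the sketch uses strict equality.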

## Pattern

```javascript
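const ZOOM_ORIGIN = 'https://applications.zoom.us';
// Run this script after the iframe is in the DOM; if the lookup returns null,
// the optional chaining below silently drops every command.
const iframe = document.querySelector('#zoom-embeddable-phone-iframe');

// Send the initial configuration. ZOOM_ORIGIN restricts who can receive it.
function initSmartEmbed(config) {
  iframe?.contentWindow?.postMessage({
    type: 'zp-init-config',
    data: config,
  }, ZOOM_ORIGIN);
}

// Ask the embedded phone to dial `number` using `callerId`.
function makeCall(number, callerId) {
  iframe?.contentWindow?.postMessage({
    type: 'zp-make-call',
    data: { number, callerId, autoDial: true },
  }, ZOOM_ORIGIN);
}

// Hypothetical placeholder: replace with your application's handler.
function handlePhoneEvent(payload) {
  console.log('Phone event:', payload.type);
}

window.addEventListener('message', (event) => {
  // Reject messages from any other origin.
  if (event.origin !== ZOOM_ORIGIN) return;
  const payload = event.data;
  if (!payload?.type) return;

  switch (payload.type) {
    case 'zp-call-ringing-event':
    case 'zp-call-connected-event':
    case 'zp-call-ended-event':
    case 'zp-call-log-completed-event':
      handlePhoneEvent(payload);
      break;
    default:
      // Ignore unknown event types.
      break;
  }
});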
```
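
`handlePhoneEvent` is application code. One possible shape is sketched here, covering the idempotency and unknown-type points from the operational notes. `createPhoneEventHandler`, its return values, and the sample IDs are hypothetical, and the sketch uses `event.id` as the identifier.

```javascript
// Hypothetical factory: builds a handler that skips repeats and unknown types.
function createPhoneEventHandler(handlers, seenKeys = new Set()) {
  return (event) => {
    const handler = handlers.get(event.type);
    if (!handler) return 'ignored'; // unknown type: do nothing

    // The identifier, when present, is `event.id`.
    // Keying on type and id keeps distinct event types apart if ids are shared.
    const key = event.id != null ? `${event.type}:${event.id}` : null;
    if (key !== null && seenKeys.has(key)) return 'duplicate';

    handler(event);
    // Record the key only after success, so a throwing handler can run again.
    if (key !== null) seenKeys.add(key);
    return 'handled';
  };
}

// Usage with a hypothetical event id.
const endedIds = [];
const handlePhoneEvent = createPhoneEventHandler(new Map([
  ['zp-call-ended-event', (event) => endedIds.push(event.id)],
]));

const results = [
  handlePhoneEvent({ type: 'zp-call-ended-event', id: 'evt-1' }), // 'handled'
  handlePhoneEvent({ type: 'zp-call-ended-event', id: 'evt-1' }), // 'duplicate'
  handlePhoneEvent({ type: 'some-future-event', id: 'evt-2' }),   // 'ignored'
];
```

The in-memory `Set` is lost on reload and grows without bound, so a real integration would likely back it with persistent, expiring storage.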

## Operational notes

- Call APIs only after iframe readiness callback.
- Persist `event.id` (if present) for idempotency.
- Keep event dispatcher tolerant to new event types.
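
The readiness rule can be enforced with a small queue. This is a minimal sketch, assuming `zp-init-config` should be the first message sent. `createReadyGate`, `send`, and `markReady` are hypothetical names, and the phone number is a placeholder.

```javascript
// Hypothetical gate: holds outgoing messages until the iframe reports ready.
function createReadyGate(post) {
  let ready = false;
  const pending = [];

  return {
    // Post immediately once ready; otherwise queue in call order.
    send(message) {
      if (ready) post(message);
      else pending.push(message);
    },
    // Call this from the iframe readiness callback; repeat calls are no-ops.
    markReady(initMessage) {
      if (ready) return;
      ready = true;
      post(initMessage); // assumption: configuration goes out first
      for (const message of pending.splice(0)) post(message);
    },
  };
}

// Usage: record message types instead of posting to a real iframe.
const sent = [];
const gate = createReadyGate((message) => sent.push(message.type));

gate.send({ type: 'zp-make-call', data: { number: '+15555550100' } }); // queued
gate.markReady({ type: 'zp-init-config', data: {} });
// sent is now ['zp-init-config', 'zp-make-call']
```

In the browser, `post` would be `(message) => iframe.contentWindow.postMessage(message, ZOOM_ORIGIN)`.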
