# Call Handling API Patterns

## Endpoint family

- `POST /phone/extension/{extensionId}/call_handling/settings/{settingType}`: add a setting.
- `PATCH /phone/extension/{extensionId}/call_handling/settings/{settingType}`: update an existing setting.
- `GET /phone/extension/{extensionId}/call_handling/settings`: read the extension's current settings.
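
The three routes share a prefix and differ in whether they take `{settingType}`. A minimal sketch of a request builder that enforces that difference, assuming the base URL `https://api.zoom.us/v2` and bearer-token auth (neither is stated in this document); `build_request` is a hypothetical helper:

```python
import json
from typing import Optional
from urllib.parse import quote
from urllib.request import Request

# Assumption: REST base URL; confirm it for your account and region.
BASE_URL = "https://api.zoom.us/v2"


def build_request(
    method: str,
    token: str,
    extension_id: str,
    setting_type: Optional[str] = None,
    body: Optional[dict] = None,
) -> Request:
    """Hypothetical helper: build (but do not send) a call-handling request."""
    # Percent-encode path segments so an ID cannot change the route.
    path = f"/phone/extension/{quote(extension_id, safe='')}/call_handling/settings"

    if method == "GET":
        if setting_type is not None:
            raise ValueError("GET does not take a settingType")
    elif method in ("POST", "PATCH"):
        if setting_type is None:
            raise ValueError(f"{method} requires a settingType")
        path += f"/{quote(setting_type, safe='')}"
    else:
        raise ValueError(f"unsupported method: {method}")

    # Assumption: OAuth bearer token in the Authorization header.
    headers = {"Authorization": f"Bearer {token}"}
    data = None
    if body is not None:
        data = json.dumps(body).encode("utf-8")
        headers["Content-Type"] = "application/json"
    return Request(BASE_URL + path, data=data, headers=headers, method=method)
```

Separating construction from sending keeps the routing rules testable without network access.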

## Supported extension targets

- Users
- Auto receptionists
- Call queues

## Common subsettings

- `custom_hours`
- `holiday`
- `call_handling`
- `call_forwarding` (primarily for user extensions)

## Practical implementation pattern

1. Read a snapshot of the current settings with `GET`.
2. Store that snapshot before any write so the previous settings are available for rollback.
3. Build small, typed `PATCH` payloads, one per subsetting.
4. Validate that external phone numbers are in E.164 format before sending them.
5. Update business, closed, and holiday hours independently.
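
One way to combine these steps is sketched here. `SettingsClient` and `apply_changes` are hypothetical helpers: the client normalizes the `GET` response into its own `{setting_type: {sub_setting: fields}}` shape, and the caller passes the name of the field that holds external numbers:

```python
import copy
import re
from typing import Protocol

# E.164 shape check: "+", a non-zero first digit, at most 15 digits in total.
E164 = re.compile(r"\+[1-9][0-9]{1,14}")


class SettingsClient(Protocol):
    """Hypothetical wrapper around the GET and PATCH endpoints."""

    def get(self, extension_id: str) -> dict: ...

    def patch(
        self, extension_id: str, setting_type: str, sub_setting: str, fields: dict
    ) -> None: ...


def apply_changes(
    client: SettingsClient,
    extension_id: str,
    changes: list[tuple[str, str, dict]],
    number_field: str,
) -> dict:
    """Apply (setting_type, sub_setting, fields) changes; return the prior snapshot."""
    # Reject malformed numbers before any call.
    for _, _, fields in changes:
        number = fields.get(number_field)
        if number is not None and not E164.fullmatch(number):
            raise ValueError(f"not an E.164 number: {number!r}")

    # The wrapper's get() returns {setting_type: {sub_setting: fields}}.
    snapshot = copy.deepcopy(client.get(extension_id))
    # Look up rollback values now, so a missing entry fails before any write.
    previous = [snapshot[kind][sub] for kind, sub, _ in changes]

    applied = []
    try:
        for (kind, sub, fields), old in zip(changes, previous):
            client.patch(extension_id, kind, sub, fields)
            applied.append((kind, sub, old))
    except Exception:
        # Restore the successful writes in reverse order, then re-raise.
        for kind, sub, old in reversed(applied):
            client.patch(extension_id, kind, sub, old)
        raise
    return snapshot
```

This rollback is best effort: re-sending old values may not clear fields that the change introduced, and the restoring calls can fail too, so persist the snapshot outside the process. The regex checks format only, not whether the number is assigned.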

## Drift watchpoints

- Enum and action values may change over time.
- Routing field names differ between documentation sections and older implementations.
- Keep a server-side validator that rejects malformed call-handling payloads before the API call.
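
A validator can absorb both kinds of drift if the accepted fields, legacy aliases, and enum values live in data rather than in code. A minimal sketch; `Rules`, `validate`, and every field name and value in `EXAMPLE_RULES` are hypothetical placeholders to replace with values from the current API reference:

```python
from dataclasses import dataclass


@dataclass(frozen=True)
class Rules:
    """Hypothetical rule set, ideally loaded from versioned config."""
    allowed_fields: frozenset[str]
    aliases: dict[str, str]  # legacy field name -> current field name
    enums: dict[str, tuple]  # field name -> accepted values


# Hypothetical placeholders, not real API field names or values.
EXAMPLE_RULES = Rules(
    allowed_fields=frozenset({"example_action", "example_target"}),
    aliases={"legacy_target": "example_target"},
    enums={"example_action": ("voicemail", "forward")},
)


def validate(fields: dict, rules: Rules) -> dict:
    """Return fields under their current names, or raise with every problem found."""
    normalized, seen, errors = {}, set(), []
    for name, value in fields.items():
        # Map legacy names to current ones before any other check.
        current = rules.aliases.get(name, name)
        if current in seen:
            errors.append(f"duplicate field: {current}")
        elif current not in rules.allowed_fields:
            errors.append(f"unknown field: {name}")
        elif current in rules.enums and value not in rules.enums[current]:
            errors.append(f"unsupported value for {current}: {value!r}")
        else:
            normalized[current] = value
        seen.add(current)
    if errors:
        raise ValueError("; ".join(errors))
    return normalized
```

Rejecting unknown fields makes a renamed field fail loudly at validation time, and updating the rules becomes a config change.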
