# CRM Sample Validation (https://github.com/zoom/CRM-Sample)

## Useful architecture patterns adopted

- Smart Embed as a dedicated iframe sidebar component.
- Server-only OAuth token handling with `next-auth` callbacks.
- API route pattern that reads the session token and calls Phone APIs with it.
- Client-side event listener for Smart Embed message events.
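
A minimal sketch of the server-only token and API route patterns, showing which data stays on the server and which reaches the browser. `ServerToken`, `ClientSession`, `toClientSession`, and `planPhoneRequest` are hypothetical names, not `next-auth` or sample APIs, and the base URL is an assumption to check against the Phone API docs.

```typescript
// Assumption: REST base URL; confirm against current Phone API docs.
const ZOOM_API_BASE = "https://api.zoom.us/v2";

// Hypothetical shape of the state kept on the server after OAuth.
interface ServerToken {
  userId: string;
  accessToken?: string;
  refreshToken?: string;
}

// Hypothetical shape exposed to the browser: no credentials.
interface ClientSession {
  userId: string;
}

// Copies only allowlisted fields, so tokens are never serialized to the client.
function toClientSession(token: ServerToken): ClientSession {
  return { userId: token.userId };
}

type RoutePlan =
  | { kind: "unauthorized"; status: 401 }
  | { kind: "upstream"; url: string; headers: Record<string, string> };

// Decides whether an API route rejects the call or forwards it with a bearer token.
function planPhoneRequest(token: ServerToken | null, path: string): RoutePlan {
  if (!token || !token.accessToken) {
    return { kind: "unauthorized", status: 401 };
  }
  return {
    kind: "upstream",
    url: `${ZOOM_API_BASE}${path}`,
    headers: { Authorization: `Bearer ${token.accessToken}` },
  };
}
```

Building the client session from an allowlist, rather than deleting known secrets, means a token field added later stays server-side by default.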

## Environment keys observed in sample

- `ZOOM_CLIENT_ID`
- `ZOOM_CLIENT_SECRET`
- `NEXTAUTH_URL`
- `NEXTAUTH_SECRET`
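
A minimal sketch of a startup check for these keys. `findMissingKeys` and `assertEnv` are hypothetical helpers.

```typescript
// Keys observed in the sample.
const SAMPLE_KEYS = [
  "ZOOM_CLIENT_ID",
  "ZOOM_CLIENT_SECRET",
  "NEXTAUTH_URL",
  "NEXTAUTH_SECRET",
];

type Env = Record<string, string | undefined>;

// Hypothetical helper: returns keys that are unset, empty, or whitespace-only.
function findMissingKeys(env: Env): string[] {
  return SAMPLE_KEYS.filter((key) => !env[key]?.trim());
}

// Hypothetical helper: throws with key names only, so secret values never reach logs.
function assertEnv(env: Env): void {
  const missing = findMissingKeys(env);
  if (missing.length > 0) {
    throw new Error(`Missing environment keys: ${missing.join(", ")}`);
  }
}
```

Call `assertEnv(process.env)` from server code only.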

## Lifecycle pattern extracted

1. User authenticates with Zoom OAuth.
2. Server stores the access and refresh tokens in session state.
3. UI renders the Smart Embed iframe.
4. UI sends the click-to-call command to the iframe and listens for its events.
5. Backend fetches call history/contact data for CRM views.
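
Step 4 can be sketched as a `postMessage` exchange with the iframe. The origin, the `zp-make-call` message type, and the `{ type, data }` envelope are assumptions to verify against the Smart Embed docs; the function and interface names are hypothetical.

```typescript
// Assumption: origin that serves the Smart Embed iframe.
const SMART_EMBED_ORIGIN = "https://applications.zoom.us";

// Assumption: messages use a { type, data } envelope.
interface EmbedMessage {
  type: string;
  data?: unknown;
}

// Minimal structural stand-ins for Window and MessageEvent.
interface PostTarget {
  postMessage(message: unknown, targetOrigin: string): void;
}
interface IncomingEvent {
  origin: string;
  data: unknown;
}

// Posts the call command; the explicit target origin keeps the number from other origins.
function sendClickToCall(target: PostTarget, phoneNumber: string): void {
  // Assumption: message type and payload field name.
  const message: EmbedMessage = { type: "zp-make-call", data: { number: phoneNumber } };
  target.postMessage(message, SMART_EMBED_ORIGIN);
}

// Builds a listener that drops foreign-origin and malformed messages.
function createEmbedListener(
  onMessage: (message: EmbedMessage) => void,
): (event: IncomingEvent) => void {
  return (event) => {
    if (event.origin !== SMART_EMBED_ORIGIN) return;
    if (typeof event.data !== "object" || event.data === null) return;
    const { type, data } = event.data as { type?: unknown; data?: unknown };
    if (typeof type !== "string") return;
    onMessage({ type, data });
  };
}
```

In the browser, pass the iframe's `contentWindow` as the target, register the listener with `window.addEventListener("message", listener)`, and remove it when the component unmounts.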

## Contradictions and drift issues found

- Sample still maps responses via `data.call_logs` (legacy shape), while the migration docs direct integrations to the call history and call element shapes.
- README references `.env.example`, but the repository provides `.env.sample`.
- Middleware matcher and route naming are inconsistent (`/call-log` vs `/call-logs`), and the `/api/calls/[id]` route that the modal uses is missing.
- Sample contains hardcoded demo records in some screens alongside live API calls.
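
A minimal sketch of a check that could catch the routing drift above by comparing referenced paths with defined routes. `matchesRoute` and `findDanglingPaths` are hypothetical helpers, and the example lists are illustrative: `/item` and `/items` are placeholders.

```typescript
// Hypothetical helper: a bracketed segment such as [id] matches one non-empty segment.
// Catch-all segments such as [...slug] are not expanded to multiple segments.
function matchesRoute(path: string, route: string): boolean {
  const pathParts = path.split("/");
  const routeParts = route.split("/");
  if (pathParts.length !== routeParts.length) return false;
  return routeParts.every((segment, i) =>
    /^\[.+\]$/.test(segment) ? pathParts[i] !== "" : segment === pathParts[i],
  );
}

// Hypothetical helper: returns referenced paths that no defined route serves.
function findDanglingPaths(referenced: string[], defined: string[]): string[] {
  return referenced.filter((path) => !defined.some((route) => matchesRoute(path, route)));
}

// Illustrative lists, with the placeholder /items as the defined route.
const definedRoutes = ["/items"];
const referencedPaths = ["/item", "/items", "/api/calls/123"];

console.log(findDanglingPaths(referencedPaths, definedRoutes).join(", "));
// prints "/item, /api/calls/123"
```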

## Guidance

- Treat the sample as an architectural reference, not a canonical API contract.
- Apply migration-safe normalizers for call history fields, so both the legacy `call_logs` shape and the newer shapes map to one internal record.
- Validate each endpoint payload against current Phone API docs.
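
A minimal sketch of such a normalizer. Only `call_logs` comes from the sample; the keys `call_history`, `call_history_uuid`, and `id` come from the Phone API service pattern example, and `CallRecord` and the function names are hypothetical.

```typescript
type RawRecord = Record<string, unknown>;

// Hypothetical internal record consumed by CRM views.
interface CallRecord {
  id: string;
  raw: RawRecord;
}

// Key names, tried in order with legacy names last.
const LIST_KEYS = ["call_history", "call_logs"];
const ID_KEYS = ["call_history_uuid", "id"];

function isRecord(value: unknown): value is RawRecord {
  return typeof value === "object" && value !== null && !Array.isArray(value);
}

// Uses the first non-empty string ID and keeps the original item for other fields.
function normalizeRecord(item: unknown): CallRecord {
  if (isRecord(item)) {
    for (const key of ID_KEYS) {
      const value = item[key];
      if (typeof value === "string" && value !== "") return { id: value, raw: item };
    }
  }
  throw new Error("Call record has no recognized ID field");
}

// Normalizes the first list found; throws when no known list key is present.
function normalizeCallHistory(data: unknown): CallRecord[] {
  if (isRecord(data)) {
    for (const key of LIST_KEYS) {
      const list = data[key];
      if (Array.isArray(list)) return list.map(normalizeRecord);
    }
  }
  throw new Error("Unrecognized call history payload shape");
}
```

Throwing on an unknown shape surfaces API drift immediately, whereas returning an empty array would look like a user with no calls.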
