# Deprecations and Migration Notes (Zoom Phone)

## Timeline extracted from docs

- Legacy Call Logs API (v1) full deprecation: **April 2026**.
- Legacy Call Log webhooks (v1) full deprecation: **May 2026**.
- Legacy array field deprecations:
  - `call_log` array: **November 2026**.
  - `call_path` array: **November 2026**.
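
A minimal sketch of a CI or startup check built on these dates. The timeline gives only month and year, so the check compares by month. The feature keys and `past_cutoff` are hypothetical names, not Zoom identifiers.

```python
from datetime import date
from typing import Iterable, List

# Each value is the (year, month) listed in the timeline.
# The keys are hypothetical labels for legacy features an integration uses.
DEPRECATION_CUTOFFS = {
    "call_logs_api_v1": (2026, 4),
    "call_log_webhooks_v1": (2026, 5),
    "call_log_array": (2026, 11),
    "call_path_array": (2026, 11),
}


def past_cutoff(in_use: Iterable[str], today: date) -> List[str]:
    """Return the in-use features whose listed month is this month or earlier, sorted.

    Names with no known cutoff are ignored.
    """
    return sorted(
        name
        for name in in_use
        if name in DEPRECATION_CUTOFFS
        and (today.year, today.month) >= DEPRECATION_CUTOFFS[name]
    )
```

Passing a future date (for example, today plus a 90-day buffer) turns the same check into an early warning.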

## API migration map

- `GET /phone/call_logs` -> `GET /phone/call_history`
- `GET /phone/call_logs/{callLogId}` -> `GET /phone/call_history/{call_history_uuid}`
- `GET /phone/call_history_detail/{callHistoryId}` -> `GET /phone/call_element/{call_element_id}`
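
A minimal sketch that flags legacy request paths and reports the replacement route from this map, for example when auditing request logs. `replacement_route` is a hypothetical helper, and it assumes the input path starts at `/phone` (no host or version prefix).

```python
import re
from typing import Optional

# Legacy path pattern -> replacement route template, per the migration map.
LEGACY_ROUTES = [
    (re.compile(r"/phone/call_logs"), "/phone/call_history"),
    (
        re.compile(r"/phone/call_logs/[^/]+"),
        "/phone/call_history/{call_history_uuid}",
    ),
    (
        re.compile(r"/phone/call_history_detail/[^/]+"),
        "/phone/call_element/{call_element_id}",
    ),
]


def replacement_route(path: str) -> Optional[str]:
    """Hypothetical helper: return the new route template, or None if not legacy.

    Assumption: `path` starts at "/phone" (no host or version prefix).
    """
    # Drop any query string and trailing slash before matching.
    path = path.split("?", 1)[0].rstrip("/")
    for pattern, template in LEGACY_ROUTES:
        if pattern.fullmatch(path):
            return template
    return None
```

The helper returns a template instead of substituting the old ID, because the map does not state that a `callLogId` or `callHistoryId` value is valid as a `call_history_uuid` or `call_element_id`.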

## Webhook migration map

- `phone.call_log_deleted` -> `phone.call_history_deleted` -> `phone.call_element_deleted`
- `phone.callee_call_log_completed` -> `phone.callee_call_history_completed` -> `phone.callee_call_element_completed`
- `phone.caller_call_log_completed` -> `phone.caller_call_history_completed` -> `phone.caller_call_element_completed`
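
A minimal sketch that resolves any event name in these chains to its newest form, so one handler can be registered per chain. The event names come from the map; `canonical_event` is a hypothetical helper.

```python
# Each chain lists event names from oldest to newest, per the migration map.
EVENT_CHAINS = [
    (
        "phone.call_log_deleted",
        "phone.call_history_deleted",
        "phone.call_element_deleted",
    ),
    (
        "phone.callee_call_log_completed",
        "phone.callee_call_history_completed",
        "phone.callee_call_element_completed",
    ),
    (
        "phone.caller_call_log_completed",
        "phone.caller_call_history_completed",
        "phone.caller_call_element_completed",
    ),
]

# Map every name in a chain to the last (newest) name in that chain.
CANONICAL_EVENTS = {name: chain[-1] for chain in EVENT_CHAINS for name in chain}


def canonical_event(name: str) -> str:
    """Hypothetical helper: return the newest name; unknown events pass through."""
    return CANONICAL_EVENTS.get(name, name)
```

This normalizes the event name only. Payload shapes may differ between generations, so keep the original name available to the parser.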

## Compatibility strategy

- Standardize stored call records on these fields:
  - `call_id`
  - `call_history_uuid`
  - `call_element_id`
- Add adapters that accept both old and new field names during transition windows.
- Prefer v3 naming for all new features and schemas.
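
A minimal sketch of such an adapter, assuming a flat payload. It writes the three standardized fields and prefers the new name when both are present. `legacy_history_id` and `legacy_element_id` are hypothetical placeholders for whichever old fields your payloads carry; `CallRecord` and the helper functions are also hypothetical.

```python
from dataclasses import dataclass
from typing import Any, Mapping, Optional, Sequence

# Standardized field -> accepted payload keys, newest first.
# Assumption: "legacy_history_id" and "legacy_element_id" are hypothetical
# placeholders, not documented Zoom field names.
FIELD_ALIASES = {
    "call_id": ("call_id",),
    "call_history_uuid": ("call_history_uuid", "legacy_history_id"),
    "call_element_id": ("call_element_id", "legacy_element_id"),
}


@dataclass(frozen=True)
class CallRecord:
    """Hypothetical storage shape that uses only the standardized names."""

    call_id: Optional[str]
    call_history_uuid: Optional[str]
    call_element_id: Optional[str]


def first_present(payload: Mapping[str, Any], keys: Sequence[str]) -> Optional[Any]:
    """Return the first non-None value among `keys`, or None."""
    for key in keys:
        if payload.get(key) is not None:
            return payload[key]
    return None


def to_call_record(payload: Mapping[str, Any]) -> CallRecord:
    """Normalize an old-style or new-style flat payload into a CallRecord."""
    return CallRecord(
        **{field: first_present(payload, keys) for field, keys in FIELD_ALIASES.items()}
    )
```

Keeping the aliases in one table means the legacy names can be removed in a single edit once the transition window closes. Add an alias only after confirming the old and new fields hold the same identifier.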
