# Zoom Phone Environment Variables

## Standard `.env` keys

| Variable | Required | Used for | Where to find |
| --- | --- | --- | --- |
| `ZOOM_CLIENT_ID` | Yes | OAuth app identity for Phone APIs | Zoom Marketplace -> General OAuth app -> App Credentials |
| `ZOOM_CLIENT_SECRET` | Yes | OAuth token exchange | Zoom Marketplace -> General OAuth app -> App Credentials |
| `ZOOM_REDIRECT_URI` | Yes (user OAuth) | OAuth callback URL | Zoom Marketplace -> OAuth redirect/allow list |
| `ZOOM_ACCOUNT_ID` | Optional (S2S patterns) | Account-level service integrations | Zoom Marketplace -> Server-to-Server OAuth app credentials |
| `ZOOM_WEBHOOK_SECRET` or `WEBHOOK_SECRET_TOKEN` | Recommended | Webhook signature verification | Zoom Marketplace -> Features -> Event Subscriptions -> Secret Token |
| `ZOOM_PHONE_SMART_EMBED_URL` | Optional | Smart Embed iframe URL override | Zoom Phone Smart Embed docs (`applications.zoom.us` path) |
| `ZOOM_PHONE_SMART_EMBED_ORIGIN` | Recommended | Allowed `postMessage` origin for Smart Embed messages | Set to `https://applications.zoom.us` |
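
The table above can be enforced at startup so a missing key fails fast. This is a minimal sketch: `loadZoomPhoneConfig`, `ZoomPhoneConfig`, and the `userOAuth` flag are hypothetical names. Preferring `ZOOM_WEBHOOK_SECRET` over `WEBHOOK_SECRET_TOKEN` and defaulting the origin are assumptions.

```typescript
type Env = Record<string, string | undefined>;

// Hypothetical config shape; each field maps to a row in the table.
interface ZoomPhoneConfig {
  clientId: string;
  clientSecret: string;
  redirectUri?: string;
  accountId?: string;
  webhookSecret?: string;
  smartEmbedUrl?: string;
  smartEmbedOrigin: string;
}

// Hypothetical helper: validates required keys and normalizes optional ones.
function loadZoomPhoneConfig(env: Env, userOAuth: boolean): ZoomPhoneConfig {
  // Treat empty or whitespace-only values as unset.
  const read = (key: string): string | undefined => env[key]?.trim() || undefined;

  const required = ["ZOOM_CLIENT_ID", "ZOOM_CLIENT_SECRET"];
  if (userOAuth) required.push("ZOOM_REDIRECT_URI"); // required for user OAuth only

  const missing = required.filter((key) => read(key) === undefined);
  if (missing.length > 0) {
    // Report key names only, never values.
    throw new Error(`Missing required env keys: ${missing.join(", ")}`);
  }

  return {
    clientId: read("ZOOM_CLIENT_ID")!,
    clientSecret: read("ZOOM_CLIENT_SECRET")!,
    redirectUri: read("ZOOM_REDIRECT_URI"),
    accountId: read("ZOOM_ACCOUNT_ID"),
    // Assumption: ZOOM_WEBHOOK_SECRET wins when both names are set.
    webhookSecret: read("ZOOM_WEBHOOK_SECRET") ?? read("WEBHOOK_SECRET_TOKEN"),
    smartEmbedUrl: read("ZOOM_PHONE_SMART_EMBED_URL"),
    // Assumption: fall back to the recommended origin when unset.
    smartEmbedOrigin:
      read("ZOOM_PHONE_SMART_EMBED_ORIGIN") ?? "https://applications.zoom.us",
  };
}
```

In a Node.js server, call `loadZoomPhoneConfig(process.env, true)` once at startup. Passing the environment as an argument keeps the function easy to test.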

## Common runtime keys

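- `NEXTAUTH_URL` (if using NextAuth): canonical URL of the app
- `NEXTAUTH_SECRET` (if using NextAuth): secret NextAuth uses to encrypt and hash tokens
- `PORT`: port the server listens on
- `NODE_ENV`: runtime mode, such as `development` or `production`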
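
These keys arrive as strings, so they may need parsing and conditional checks. A minimal sketch follows, assuming a hypothetical `loadRuntimeConfig` helper, a hypothetical `useNextAuth` flag, and an assumed default port of `3000`.

```typescript
type Env = Record<string, string | undefined>;

// Hypothetical config shape for the runtime keys.
interface RuntimeConfig {
  port: number;
  isProduction: boolean;
  nextAuth?: { url: string; secret: string };
}

// Hypothetical helper: parses PORT and checks NextAuth keys only when needed.
function loadRuntimeConfig(env: Env, useNextAuth: boolean): RuntimeConfig {
  // Assumption: default to port 3000 when PORT is unset or empty.
  const port = Number(env.PORT || "3000");
  if (!Number.isInteger(port) || port < 1 || port > 65535) {
    throw new Error(`Invalid PORT: ${env.PORT}`);
  }

  const config: RuntimeConfig = {
    port,
    isProduction: env.NODE_ENV === "production",
  };

  if (useNextAuth) {
    const { NEXTAUTH_URL: url, NEXTAUTH_SECRET: secret } = env;
    // Assumption: both keys are mandatory once NextAuth is enabled.
    if (!url || !secret) {
      throw new Error("NEXTAUTH_URL and NEXTAUTH_SECRET are required with NextAuth");
    }
    config.nextAuth = { url, secret };
  }
  return config;
}
```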

## Notes

- Keep OAuth secrets such as `ZOOM_CLIENT_SECRET` on the server; never ship them to the browser.
- Smart Embed approved domains are configured in Marketplace app settings, not in `.env`.
- Re-authorize the app after changing scopes so that newly issued tokens carry the updated scopes.
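
One way to keep secrets server-side is to send the browser an explicit allowlist of keys instead of the whole environment. This is a minimal sketch: `toClientConfig` and `isTrustedEmbedMessage` are hypothetical helpers, and treating only the two Smart Embed keys as browser-safe is an assumption.

```typescript
type Env = Record<string, string | undefined>;

// Assumption: only these non-secret keys are needed in the browser.
const CLIENT_SAFE_KEYS = [
  "ZOOM_PHONE_SMART_EMBED_URL",
  "ZOOM_PHONE_SMART_EMBED_ORIGIN",
] as const;

// Hypothetical server-side helper: copies allowlisted keys and drops the rest.
function toClientConfig(env: Env): Record<string, string> {
  const config: Record<string, string> = {};
  for (const key of CLIENT_SAFE_KEYS) {
    const value = env[key];
    if (value) config[key] = value;
  }
  return config;
}

// Hypothetical browser-side helper: exact match, so lookalike hosts are rejected.
function isTrustedEmbedMessage(
  event: { origin: string },
  allowedOrigin: string | undefined,
): boolean {
  return allowedOrigin !== undefined && event.origin === allowedOrigin;
}
```

With an allowlist, a newly added secret stays out of the browser by default. In the browser, call `isTrustedEmbedMessage` at the top of the `message` event listener and ignore any event for which it returns `false`.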
