---
title: "Forum-Derived Top Questions (Phone)"
---

# Forum-Derived Top Questions (Phone)

Use this as a checklist of the most common recent Developer Forum questions about Zoom Phone integrations.

## Fast Routing Questions (Ask First)

- Integration surface: Smart Embed, Phone REST API, webhooks, or URI launch (`zoomphonecall://`, `zoomphonesms://`).
- App/auth type: Server-to-Server (S2S) OAuth vs user OAuth, and which account or user the token acts as.
- Account posture: Zoom Phone license assigned, user enabled, admin permissions, site/queue scope.
- Exact failure: HTTP status + Zoom `code`/`message` + endpoint/event name + sample payload.
- Correlation IDs available: `call_id`, `call_history_uuid`, `call_element_id`, recording ID.
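
These routing questions can be captured as an intake record so it is obvious what still needs asking. A minimal sketch; `PhoneTriage`, its field names, and `missingTriageFields` are hypothetical and not part of any Zoom schema.

```typescript
// Hypothetical intake record: field names are illustrative, not a Zoom schema.
interface PhoneTriage {
  surface?: "smart-embed" | "rest-api" | "webhook" | "uri-launch";
  authType?: "s2s-oauth" | "user-oauth";
  actingAs?: string; // account or user the token acts as
  phoneLicensed?: boolean;
  failure?: {
    httpStatus: number;
    code?: number;
    message?: string;
    endpointOrEvent: string;
  };
  correlationIds?: Record<string, string>; // e.g. call_id, call_history_uuid
}

const TRIAGE_FIELDS: (keyof PhoneTriage)[] = [
  "surface",
  "authType",
  "actingAs",
  "phoneLicensed",
  "failure",
  "correlationIds",
];

// Hypothetical helper: lists the routing questions that are still unanswered.
function missingTriageFields(report: PhoneTriage): string[] {
  // Compare with undefined so that `phoneLicensed: false` counts as an answer.
  return TRIAGE_FIELDS.filter((field) => report[field] === undefined);
}
```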

## Smart Embed Sign-In or Calling Fails

Common asks:
- Smart Embed shows the login prompt, but sign-in never completes.
- Widget loads, but outbound/inbound calling does not work.
- `zp-make-call` and search-and-match behave inconsistently.

Answer pattern:
- Confirm the approved Smart Embed domain exactly matches the origin the app runs on at runtime.
- Confirm the `origin` parameter is domain-level where required, with no extra or mismatched path.
- Verify Zoom client sign-in state and account licensing prerequisites.
- Add strict `postMessage` origin checks and validate the order of initialization events.
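
The origin and init-sequence checks can be sketched as below. This assumes Smart Embed messages have a `{ type, data }` shape; `toOrigin`, `createMessageHandler`, and `createSender` are hypothetical helpers. Confirm the widget's origin and its readiness signal against the Smart Embed documentation.

```typescript
// Assumption: messages look like { type: "zp-...", data: ... }.
interface EmbedMessage {
  type: string;
  data?: unknown;
}

// Hypothetical helper: reduces a URL to scheme + host + port, dropping the path.
function toOrigin(url: string): string {
  return new URL(url).origin;
}

// Hypothetical helper: accepts only well-formed messages from the trusted origin.
function createMessageHandler(
  trustedOrigin: string,
  onMessage: (msg: EmbedMessage) => void,
) {
  return (evt: { origin: string; data: unknown }): boolean => {
    // Exact match; prefix or substring checks accept lookalike domains.
    if (evt.origin !== trustedOrigin) return false;
    const msg = evt.data as Partial<EmbedMessage> | null;
    if (typeof msg !== "object" || msg === null || typeof msg.type !== "string") {
      return false;
    }
    onMessage(msg as EmbedMessage);
    return true;
  };
}

// Hypothetical helper: queues commands until the widget is known to be ready.
function createSender(
  post: (msg: EmbedMessage, targetOrigin: string) => void,
  targetOrigin: string,
) {
  let ready = false;
  const queue: EmbedMessage[] = [];
  return {
    send(msg: EmbedMessage): void {
      if (ready) post(msg, targetOrigin);
      else queue.push(msg);
    },
    markReady(): void {
      ready = true;
      // Flush in the order the commands were issued.
      queue.splice(0).forEach((msg) => post(msg, targetOrigin));
    },
  };
}
```

In the browser, register the handler with `window.addEventListener("message", handler)` and have `post` call the iframe's `contentWindow.postMessage` with the explicit target origin instead of `"*"`.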

## `call_logs` to `call_history` Migration Gaps

Common asks:
- Missing fields after migrating to `call_history`.
- Existing call analytics pipelines break after moving off the deprecated `call_logs` endpoints.

Answer pattern:
- Treat migration as a schema migration, not a drop-in endpoint swap.
- Build a mapping layer from legacy fields to current call history/call element fields.
- Persist both legacy and new IDs during the transition so records can be reconciled.
- Update downstream reports that depend on removed fields.
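
One way to build the mapping layer is a lookup table from each legacy field a report reads to its current source. In this sketch every name in `FIELD_MAP` is a placeholder to replace after comparing the two schemas, and `toLegacyShape` is a hypothetical helper. It also assumes the current record carries `call_history_uuid` and `call_element_id` under those keys.

```typescript
type Row = Record<string, unknown>;

// Placeholder names, not real Zoom fields. null marks a field with no replacement.
const FIELD_MAP: Record<string, string | null> = {
  legacy_started_at: "started_at",
  legacy_result: "result",
  legacy_removed_field: null,
};

interface MappedCall {
  fields: Row; // values under the names existing reports expect
  gaps: string[]; // legacy fields that could not be filled
  ids: { legacyId?: string; callHistoryUuid?: unknown; callElementId?: unknown };
}

// Hypothetical helper: projects a current record onto the legacy report shape.
function toLegacyShape(current: Row, legacyId?: string): MappedCall {
  const fields: Row = {};
  const gaps: string[] = [];
  for (const [legacyField, currentField] of Object.entries(FIELD_MAP)) {
    if (currentField !== null && current[currentField] !== undefined) {
      fields[legacyField] = current[currentField];
    } else {
      // Record the gap instead of inventing a default value.
      gaps.push(legacyField);
    }
  }
  // Keep old and new IDs side by side (the record keys are an assumption).
  const ids = {
    legacyId,
    callHistoryUuid: current.call_history_uuid,
    callElementId: current.call_element_id,
  };
  return { fields, gaps, ids };
}
```

The `gaps` list doubles as the work list for reports that need updating.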

## Recording and Download URL Auth Errors

Common asks:
- `download_url` returns 401/403.
- `Invalid access token, does not contain scopes` on recordings/transcripts.

Answer pattern:
- Generate a fresh token from the app that owns the needed scopes.
- Re-authorize after scope changes; verify the scopes on the issued token, not just the app config.
- Preserve auth headers across redirects where needed, since many HTTP clients drop `Authorization` when a redirect changes origin.
- Keep a bounded fallback retry path for temporary scope/permission regressions.
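
A server-side sketch of the scope check and redirect handling, assuming Node.js 18+ (global `fetch`), a space-delimited scope string on the token response, and `zoom.us` hosts as the only ones that should receive the token. `missingScopes`, `isTrustedHost`, and `downloadWithAuth` are hypothetical helpers.

```typescript
// Assumption: the token response lists granted scopes as a space-delimited string.
function missingScopes(granted: string, required: string[]): string[] {
  const have = new Set(granted.split(/\s+/).filter(Boolean));
  return required.filter((scope) => !have.has(scope));
}

// Assumption: only HTTPS zoom.us hosts should receive the bearer token.
function isTrustedHost(url: string): boolean {
  const { protocol, hostname } = new URL(url);
  return (
    protocol === "https:" &&
    (hostname === "zoom.us" || hostname.endsWith(".zoom.us"))
  );
}

// Hypothetical helper: follows redirects manually, choosing headers per hop.
async function downloadWithAuth(
  downloadUrl: string,
  token: string,
  fetchFn: typeof fetch = fetch,
  maxHops = 5,
): Promise<Response> {
  let current = downloadUrl;
  for (let hop = 0; hop <= maxHops; hop++) {
    const headers: Record<string, string> = isTrustedHost(current)
      ? { Authorization: `Bearer ${token}` }
      : {};
    const res = await fetchFn(current, { headers, redirect: "manual" });
    const next = res.headers.get("location");
    // Anything other than a redirect (including 401/403) goes back to the caller.
    if (res.status < 300 || res.status >= 400 || !next) return res;
    // Resolve relative Location values against the current URL.
    current = new URL(next, current).toString();
  }
  throw new Error(`Exceeded ${maxHops} redirects for ${downloadUrl}`);
}
```

The allowlist keeps the token from leaking if a redirect leaves Zoom's domain. This pattern does not carry over to browsers, where `redirect: "manual"` hides the `Location` header.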

## "Zoom Phone Has Not Been Enabled" (`2013`/`2031`)

Common asks:
- Token works for some APIs/users, but Phone endpoints return a "not enabled" error.

Answer pattern:
- Verify `account_id` is present in the S2S token request and the token was issued for the expected account.
- Verify the target users have a Zoom Phone entitlement.
- Verify the caller/admin context has permission for account-level Phone resources.
- Re-test with one known-good licensed admin and one known-good licensed user.
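
The token check and the two-user re-test can be sketched as follows. The token URL and `account_credentials` grant are assumed from Zoom's Server-to-Server OAuth flow, so confirm them against current docs. Both helpers are hypothetical, and `suggestNextCheck` is a rough heuristic, not a Zoom diagnostic.

```typescript
// Assumption: S2S tokens come from this URL using the account_credentials grant.
const TOKEN_URL = "https://zoom.us/oauth/token";

// Hypothetical helper: builds the request and fails early without account_id.
function buildS2STokenRequest(
  accountId: string,
  clientId: string,
  clientSecret: string,
) {
  if (!accountId) throw new Error("account_id is required for an S2S token");
  const body = new URLSearchParams({
    grant_type: "account_credentials",
    account_id: accountId,
  });
  return {
    url: TOKEN_URL,
    init: {
      method: "POST",
      headers: {
        Authorization: `Basic ${btoa(`${clientId}:${clientSecret}`)}`,
        "Content-Type": "application/x-www-form-urlencoded",
      },
      body: body.toString(),
    },
  };
}

const NOT_ENABLED_CODES = [2013, 2031];

// Heuristic: pass the Zoom error code from each known-good re-test (null = success).
function suggestNextCheck(adminCode: number | null, userCode: number | null): string {
  const failed = (code: number | null) =>
    code !== null && NOT_ENABLED_CODES.includes(code);
  if (failed(adminCode) && failed(userCode)) return "token account";
  if (failed(adminCode) || failed(userCode)) return "caller permissions";
  // Neither known-good identity hit the error, so suspect the original target user.
  return "target user entitlement";
}
```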

## Webhooks: Missing Events or Duplicates

Common asks:
- Expected call events not received.
- Missed-call events delivered more than once.

Answer pattern:
- Acknowledge webhooks quickly with `200`/`204` and process asynchronously.
- Make processing idempotent, keyed by event ID or call identifiers.
- Expect retries and occasional out-of-order delivery.
- Validate event subscription scope and check webhook logs before concluding that delivery failed.
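
A minimal sketch of fast acknowledgement plus idempotency. `InboundEvent` is a hypothetical normalized shape you would fill from the real payload, the in-memory `Set` stands in for a durable store, and request signature verification is assumed to happen before this step.

```typescript
// Hypothetical normalized event; populate it from the real webhook payload.
interface InboundEvent {
  eventName: string;
  callId: string;
  eventId?: string; // preferred key when a unique ID is available
  partyId?: string; // separates legs of the same call
}

// Prefer the event ID; otherwise combine event name and call identifiers.
function idempotencyKey(evt: InboundEvent): string {
  return evt.eventId ?? [evt.eventName, evt.callId, evt.partyId ?? ""].join("|");
}

// Hypothetical factory: the returned function yields the HTTP status to send.
function createWebhookReceiver(enqueue: (evt: InboundEvent) => void) {
  const seen = new Set<string>(); // stand-in for a shared, durable store
  return (evt: InboundEvent): number => {
    const key = idempotencyKey(evt);
    // Acknowledge duplicates too, so the sender has no reason to retry them.
    if (seen.has(key)) return 200;
    try {
      enqueue(evt); // hand off only; heavy processing happens in a worker
    } catch {
      return 500; // not marked as seen, so a redelivery can still be accepted
    }
    seen.add(key);
    return 200;
  };
}
```

Including the event name in the fallback key matters: `call_id` alone would collapse different lifecycle events for the same call into one.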

## Correlating Calls Across APIs and Events

Common asks:
- Hard to tie recordings, call path/history, and webhook events to one interaction.

Answer pattern:
- Persist all call identifiers emitted at each lifecycle phase.
- Build a correlation table keyed by your internal interaction ID.
- Do not rely on a single identifier across all endpoints.
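
A sketch of the correlation table, assuming each stored identifier belongs to exactly one interaction. `CorrelationTable`, the `recording_id` key, and the `int-N` ID format are hypothetical, and a real deployment would back this with a database table.

```typescript
// recording_id is an illustrative key for the recording ID.
type IdType = "call_id" | "call_history_uuid" | "call_element_id" | "recording_id";
type CallIds = Partial<Record<IdType, string>>;

// Hypothetical in-memory table: "<idType>:<value>" -> internal interaction ID.
class CorrelationTable {
  private index = new Map<string, string>();
  private counter = 0;

  // Records every ID seen together and returns the owning interaction ID.
  link(ids: CallIds): string {
    const keys = Object.entries(ids)
      .filter(([, value]) => Boolean(value))
      .map(([idType, value]) => `${idType}:${value}`);
    const known = keys
      .map((key) => this.index.get(key))
      .filter((id): id is string => id !== undefined);
    const target = known[0] ?? `int-${++this.counter}`;
    // A later record can bridge two interactions; repoint both to one ID.
    this.index.forEach((id, key) => {
      if (known.includes(id)) this.index.set(key, target);
    });
    keys.forEach((key) => this.index.set(key, target));
    return target;
  }

  lookup(idType: IdType, value: string): string | undefined {
    return this.index.get(`${idType}:${value}`);
  }
}
```

The merge step covers out-of-order arrival: a recording and a webhook may start as separate interactions until a record containing both IDs joins them.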

## Pagination and Incomplete Result Sets

Common asks:
- `/phone/users` or call list endpoints appear to miss records.

Answer pattern:
- Keep requesting pages until `next_page_token` comes back empty.
- Keep query filters identical across page requests.
- Add deduplication and per-page audit logging to detect loops or repeated pages.
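
The pagination rules can be sketched as one loop. `fetchAll` is a hypothetical helper; it assumes you supply a `fetchPage` function that calls the endpoint and copies its result array into `items`, and that each record has a unique `id`.

```typescript
// Assumption: fetchPage adapts the endpoint's response to this shape.
interface Page<T> {
  items: T[];
  next_page_token?: string;
}

// Hypothetical helper: drains a paginated endpoint with dedupe and loop detection.
async function fetchAll<T extends { id: string }>(
  fetchPage: (params: URLSearchParams) => Promise<Page<T>>,
  filters: Record<string, string>,
  log: (line: string) => void = console.log,
): Promise<T[]> {
  const byId = new Map<string, T>();
  const seenTokens = new Set<string>();
  let token = "";
  let pageNumber = 0;
  do {
    // Rebuild from the same filters each time; only the token changes.
    const params = new URLSearchParams(filters);
    if (token) params.set("next_page_token", token);
    const page = await fetchPage(params);
    const before = byId.size;
    page.items.forEach((item) => byId.set(item.id, item));
    // Audit line: "new" lower than "received" signals duplicate records.
    log(`page=${++pageNumber} received=${page.items.length} new=${byId.size - before}`);
    token = page.next_page_token ?? "";
    if (seenTokens.has(token)) {
      throw new Error(`Pagination loop detected after page ${pageNumber}`);
    }
    seenTokens.add(token);
  } while (token);
  return Array.from(byId.values());
}
```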
