# Smart Embed Event Contract

## Core initialization and command messages

- `zp-init-config`
- `zp-make-call`
- `zp-input-sms`
- `zp-contact-search-response`
- `zp-contact-match-response`
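
A minimal sketch of sending these messages from the host page, assuming they travel over `postMessage` to the embed iframe in a `{ type, data }` envelope. The envelope shape is an assumption, and `EmbedWindow` and `sendCommand` are hypothetical names.

```typescript
// Origin of the Smart Embed iframe.
const ZOOM_ORIGIN = "https://applications.zoom.us";

type SmartEmbedCommand =
  | "zp-init-config"
  | "zp-make-call"
  | "zp-input-sms"
  | "zp-contact-search-response"
  | "zp-contact-match-response";

// Hypothetical: the only part of the iframe's Window that is needed here.
interface EmbedWindow {
  postMessage(message: unknown, targetOrigin: string): void;
}

// Hypothetical helper. Assumption: messages use a { type, data } envelope.
function sendCommand(
  target: EmbedWindow,
  type: SmartEmbedCommand,
  data: Record<string, unknown>,
): void {
  // An explicit targetOrigin (not "*") stops delivery to any other origin.
  target.postMessage({ type, data }, ZOOM_ORIGIN);
}
```

In a browser, pass the iframe's `contentWindow` as `target`. The fields inside `data` differ per command and should be taken from the Smart Embed documentation.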

## Core emitted event types

- `zp-call-ringing-event`
- `zp-call-connected-event`
- `zp-call-ended-event`
- `zp-call-log-completed-event`
- `zp-call-recording-completed-event`
- `zp-call-voicemail-received-event`
- `zp-ai-call-summary-event`
- `zp-sms-log-event`
- `zp-save-log-event`
- `zp-contact-search-event`
- `zp-contact-match-event`
- `zp-notes-save-event`
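
One way to use this list is as a single source of truth for both a compile-time type and a runtime check. The sketch below assumes each event carries its name as a string plus an object payload; `isEmittedEventType`, `Handler`, and `dispatch` are hypothetical names.

```typescript
const EMITTED_EVENT_TYPES = [
  "zp-call-ringing-event",
  "zp-call-connected-event",
  "zp-call-ended-event",
  "zp-call-log-completed-event",
  "zp-call-recording-completed-event",
  "zp-call-voicemail-received-event",
  "zp-ai-call-summary-event",
  "zp-sms-log-event",
  "zp-save-log-event",
  "zp-contact-search-event",
  "zp-contact-match-event",
  "zp-notes-save-event",
] as const;

// Union type derived from the array, so the two cannot drift apart.
type EmittedEventType = (typeof EMITTED_EVENT_TYPES)[number];

// Assumption: the payload is a plain object.
type Handler = (data: Record<string, unknown>) => void;

// Hypothetical type guard: narrows a string to a known event type.
function isEmittedEventType(value: string): value is EmittedEventType {
  return (EMITTED_EVENT_TYPES as readonly string[]).includes(value);
}

// Hypothetical dispatcher: returns true only when a handler actually ran.
function dispatch(
  handlers: Partial<Record<EmittedEventType, Handler>>,
  type: string,
  data: Record<string, unknown>,
): boolean {
  if (!isEmittedEventType(type)) return false;
  const handler = handlers[type];
  if (!handler) return false;
  handler(data);
  return true;
}
```

`Partial` lets an integration subscribe to only the events it needs, while a misspelled event name in the handler map still fails type checking.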

## Field-level reliability notes

- `callId` appears early in the call lifecycle.
- `callLogId` appears in completion-oriented events, so do not rely on it in earlier ones.
- `event.id` can serve as a deduplication key for idempotent handling.
- Additional flags can appear (for example, fields tied to `enableAutoLog` behavior).

## Security and resilience

- Validate `event.origin === "https://applications.zoom.us"` before reading the message payload.
- Keep the parser permissive so new optional fields do not cause failures.
- Route unknown event types to structured logs instead of raising hard failures.
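
A minimal sketch combining the three rules, assuming the payload arrives in the message's `data` as an object with a string `type`. `RawMessage`, `ParsedEvent`, `parseMessage`, and the log entry fields are hypothetical.

```typescript
const ZOOM_ORIGIN = "https://applications.zoom.us";

// Hypothetical: the subset of a browser MessageEvent used here.
interface RawMessage {
  origin: string;
  data: unknown;
}

// Only `type` is required; unrecognized fields pass through untouched.
interface ParsedEvent {
  type: string;
  [extra: string]: unknown;
}

// Hypothetical parser: returns null for anything that should not be handled.
function parseMessage(
  event: RawMessage,
  knownTypes: ReadonlySet<string>,
  log: (entry: Record<string, unknown>) => void,
): ParsedEvent | null {
  // Exact match: a prefix check would also accept look-alike hosts.
  if (event.origin !== ZOOM_ORIGIN) return null;

  // Assumption: the payload is an object with a string `type`.
  const payload = event.data;
  if (typeof payload !== "object" || payload === null) {
    log({ reason: "malformed-payload" });
    return null;
  }
  const type = (payload as { type?: unknown }).type;
  if (typeof type !== "string") {
    log({ reason: "missing-type" });
    return null;
  }

  // Unknown types are logged rather than thrown.
  if (!knownTypes.has(type)) {
    log({ reason: "unknown-event-type", type });
    return null;
  }
  return payload as ParsedEvent;
}
```

In a browser, call it from a `window.addEventListener("message", ...)` listener. Messages from other origins are dropped silently because unrelated frames and scripts can post to the same window.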
