# Zoom Phone Source Map

Crawl details:
- Source: `https://developers.zoom.us/docs/phone/`
- Config: depth `10`, concurrency `10`, Android docs excluded.

## Processed pages

- `call-data.md`
- `call-handling.md`
- `create-app.md`
- `first-app.md`
- `integrate-with-zoom-phone.md`
- `migrate.md`
- `outbound-call.md`
- `outbound-sms.md`
- `smart-embed-guide.md`
- `smart-embed.md`
- `start.md`
- `webhook-migrate.md`

## Mapping to skill docs

- App setup + OAuth -> [../SKILL.md](../SKILL.md), [environment-variables.md](environment-variables.md)
- Smart Embed lifecycle/events -> `examples/smart-embed-postmessage-bridge.md`, `references/smart-embed-event-contract.md`
- Call handling admin API -> `references/call-handling-patterns.md`
- API/webhook migration timeline -> `references/deprecations-and-migrations.md`
- CRM sample validation -> `references/crm-sample-validation.md`
