# Zoom Phone High-Level Scenarios

## 1) Smart Embed CRM Softphone

Use Smart Embed in a CRM sidebar to place and receive calls, then log each call's outcome to the matching CRM record.
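
A minimal sketch of the logging half. Smart Embed runs in an iframe and reports events through `postMessage`. `CrmCallRecord` and the `save` callback are hypothetical.

```typescript
// Smart Embed origin and event name.
const ZOOM_ORIGIN = "https://applications.zoom.us";
const CALL_LOG_EVENT = "zp-call-log-completed-event";

// The subset of a browser MessageEvent this listener reads.
interface EmbedMessage {
  origin: string;
  data: unknown;
}

// Hypothetical CRM row: an event snapshot keyed by call ID.
interface CrmCallRecord {
  callId: string;
  snapshot: unknown;
}

// Returns a listener that reports whether it saved a record.
function createSoftphoneListener(save: (record: CrmCallRecord) => void) {
  return (event: EmbedMessage): boolean => {
    // Any frame can post to the page, so reject unknown origins first.
    if (event.origin !== ZOOM_ORIGIN) return false;

    const msg = event.data as { type?: string; data?: { callId?: string } } | null;
    if (!msg || msg.type !== CALL_LOG_EVENT) return false;

    // Skip payloads without a call ID, since they cannot be matched later.
    const payload = msg.data;
    if (!payload || !payload.callId) return false;

    save({
      callId: payload.callId,
      snapshot: payload,
    });
    return true;
  };
}
```

In the sidebar page, register it with `window.addEventListener("message", createSoftphoneListener(saveToCrm))`, where `saveToCrm` is your own CRM write.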

## 2) Click-to-Call from Lead Table

Start calls from contact rows with `zp-make-call` or a URI scheme launch, and subscribe to call status events to keep the UI up to date.
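
One way to combine both launch paths is to prefer the embedded phone and fall back to a URI when it is not loaded. In this sketch, the origin, the `number` and `autoDial` fields, the `zoomphonecall://` scheme, and the status event names are assumptions; `clickToCall` and `rowStatus` are hypothetical helpers.

```typescript
// Assumed target origin for the Smart Embed iframe.
const ZOOM_ORIGIN = "https://applications.zoom.us";

// The part of the iframe's contentWindow this sketch needs.
interface EmbedWindow {
  postMessage(message: unknown, targetOrigin: string): void;
}

// Hypothetical helper: dials through the embed if present, else opens a URI.
function clickToCall(
  phone: string,
  embed: EmbedWindow | null,
  openUri: (uri: string) => void,
): "embed" | "uri" {
  // Drop spaces, dashes, and parentheses; keep digits and "+".
  const dialable = phone.replace(/[^\d+]/g, "");

  if (embed) {
    // Payload field names are assumptions.
    embed.postMessage(
      { type: "zp-make-call", data: { number: dialable, autoDial: true } },
      ZOOM_ORIGIN,
    );
    return "embed";
  }

  // Assumed call URI scheme.
  openUri(`zoomphonecall://${dialable}`);
  return "uri";
}

// Assumed status event names mapped to row labels.
const STATUS_LABELS = new Map<string, string>([
  ["zp-call-ringing-event", "Ringing"],
  ["zp-call-connected-event", "On call"],
  ["zp-call-ended-event", "Ended"],
]);

// Unknown events leave the current label unchanged.
function rowStatus(eventType: string, current: string): string {
  return STATUS_LABELS.get(eventType) ?? current;
}
```

The return value tells the row which path was taken, which helps if only the embed path delivers status events back to the page.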

## 3) SMS Follow-Up Automation

Launch SMS conversations with `zoomphonesms://`, and use Smart Embed SMS events to trigger follow-up tasks and SLA timers.
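
A minimal sketch of the SLA side: an inbound message starts a reply deadline, and an outbound message to the same contact clears it. The `callerid` query parameter is an assumption, and `SmsEvent` is a hypothetical shape you would normalize Smart Embed SMS events into.

```typescript
// Builds an SMS launch URI; the "callerid" parameter is an assumption.
function smsUri(to: string, from: string): string {
  return `zoomphonesms://${to}?callerid=${encodeURIComponent(from)}`;
}

// Hypothetical normalized form of a Smart Embed SMS event.
interface SmsEvent {
  contact: string;
  direction: "inbound" | "outbound";
  timestampMs: number;
}

class SmsSlaTracker {
  private readonly slaMs: number;
  private readonly dueAt = new Map<string, number>();

  constructor(slaMs: number) {
    this.slaMs = slaMs;
  }

  record(event: SmsEvent): void {
    if (event.direction === "outbound") {
      // A reply satisfies the SLA for this contact.
      this.dueAt.delete(event.contact);
    } else if (!this.dueAt.has(event.contact)) {
      // Only the first unanswered message sets the deadline.
      this.dueAt.set(event.contact, event.timestampMs + this.slaMs);
    }
  }

  // Contacts whose deadline has passed and need a follow-up task.
  overdue(nowMs: number): string[] {
    return Array.from(this.dueAt)
      .filter(([, due]) => due < nowMs)
      .map(([contact]) => contact);
  }
}
```

Keeping the first deadline prevents a contact who sends several messages from pushing their own SLA back. Poll `overdue(Date.now())` on an interval to create tasks.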

## 4) Call Disposition + Notes Pipeline

Use `zp-save-log-event` and `zp-notes-save-event` to capture custom dispositions and notes, then sync them to third-party systems.

## 5) Real-Time Supervisor Dashboard

Use `phone.*` webhooks and call events to track active, missed, and rejected calls, along with queue pressure.
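
A minimal sketch of the dashboard state, using sets of call IDs so a redelivered webhook is not counted twice. The specific `phone.*` event names are assumptions, `PhoneEvent` is a hypothetical normalized payload, and queue pressure is approximated here as the number of calls still ringing.

```typescript
// Hypothetical normalized webhook payload.
interface PhoneEvent {
  event: string;
  callId: string;
}

class SupervisorStats {
  private readonly ringing = new Set<string>();
  private readonly active = new Set<string>();
  private readonly missed = new Set<string>();
  private readonly rejected = new Set<string>();

  // Event names below are assumptions; confirm them in the webhook reference.
  apply({ event, callId }: PhoneEvent): void {
    switch (event) {
      case "phone.callee_ringing":
        this.ringing.add(callId);
        break;
      case "phone.callee_answered":
        this.ringing.delete(callId);
        this.active.add(callId);
        break;
      case "phone.callee_missed":
        this.ringing.delete(callId);
        this.missed.add(callId);
        break;
      case "phone.callee_rejected":
        this.ringing.delete(callId);
        this.rejected.add(callId);
        break;
      case "phone.callee_ended":
        this.ringing.delete(callId);
        this.active.delete(callId);
        break;
    }
  }

  // Counts for the dashboard; "waiting" stands in for queue pressure.
  snapshot() {
    return {
      waiting: this.ringing.size,
      active: this.active.size,
      missed: this.missed.size,
      rejected: this.rejected.size,
    };
  }
}
```

The sketch assumes events arrive in order and that each call rings one callee. Queue calls offered to several agents would need a key that includes the callee, and webhook signatures should be verified before `apply` runs.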

## 6) Call History Modernization

Migrate from legacy call log fields to call history and call element IDs while staying backward compatible with old records.
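
One compatibility approach is a single resolver that prefers the newer IDs and falls back to the legacy one. The field names `call_element_id` and `call_history_uuid` are the standardized storage fields; `call_log_id` is a placeholder for whatever your stored records use for the legacy call log ID.

```typescript
// Stored record; call_log_id is a placeholder for your legacy ID field.
interface StoredCall {
  call_element_id?: string;
  call_history_uuid?: string;
  call_log_id?: string;
}

// Tagging the ID with its kind tells callers which lookup to perform.
interface CallRef {
  kind: "element" | "history" | "legacy_log";
  id: string;
}

// Prefers newer IDs; returns null when the record has none.
function resolveCallRef(record: StoredCall): CallRef | null {
  if (record.call_element_id) return { kind: "element", id: record.call_element_id };
  if (record.call_history_uuid) return { kind: "history", id: record.call_history_uuid };
  if (record.call_log_id) return { kind: "legacy_log", id: record.call_log_id };
  return null;
}

// Records that still resolve only to a legacy ID are backfill candidates.
function needsBackfill(records: StoredCall[]): StoredCall[] {
  return records.filter((record) => resolveCallRef(record)?.kind === "legacy_log");
}
```

Routing every read through `resolveCallRef` keeps the fallback in one place, so it can be removed once `needsBackfill` returns an empty list.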

## 7) Call Handling Admin Automation

Use call handling APIs to standardize business-hours, closed-hours, and holiday routing for users, auto receptionists, and call queues.
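
A sketch of the planning step: compare each extension's current routing with a standard policy and list only the settings that differ. All type names, period keys, and action values are hypothetical and do not mirror the API schema; mapping each change to a call handling API request is left out.

```typescript
// Hypothetical model; these names do not mirror the Zoom API schema.
type ExtensionType = "user" | "auto_receptionist" | "call_queue";
type Period = "business" | "closed" | "holiday";
type Routing = Record<Period, string>;

interface Extension {
  id: string;
  type: ExtensionType;
  current: Partial<Routing>;
}

interface Change {
  extensionId: string;
  period: Period;
  from: string | null;
  to: string;
}

const PERIODS: Period[] = ["business", "closed", "holiday"];

// Lists every setting that differs from the policy for that extension type.
function planChanges(
  extensions: Extension[],
  policy: Record<ExtensionType, Routing>,
): Change[] {
  const changes: Change[] = [];
  for (const ext of extensions) {
    for (const period of PERIODS) {
      const desired = policy[ext.type][period];
      const actual = ext.current[period] ?? null; // null means not configured
      if (actual !== desired) {
        changes.push({ extensionId: ext.id, period, from: actual, to: desired });
      }
    }
  }
  return changes;
}
```

Separating plan from apply gives admins a dry run to review, and a rerun after a successful apply should produce an empty plan.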

## 8) Blended Phone + Contact Center Journey

Route phone interactions into Contact Center follow-up or escalation workflows using shared CRM context.
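
A minimal sketch of the routing decision, assuming the CRM supplies the shared context. The fields, the rules, and the threshold of three recent calls are hypothetical; submitting the handoff to Contact Center is left out.

```typescript
// Hypothetical summary of a finished phone interaction.
interface PhoneInteraction {
  callId: string;
  result: "answered" | "missed";
  disposition?: string;
}

// Hypothetical CRM context shared by both products.
interface CrmContext {
  contactId: string;
  openCaseId?: string;
  recentCallCount: number;
}

interface Handoff {
  workflow: "follow_up" | "escalation";
  callId: string;
  context: CrmContext;
}

const REPEAT_CALL_THRESHOLD = 3; // Assumed value; tune per team.

// Returns null when the call needs no Contact Center work.
function routeToContactCenter(call: PhoneInteraction, context: CrmContext): Handoff | null {
  // Repeated calls on an open case are treated as an unresolved issue.
  const repeatOnOpenCase =
    context.openCaseId !== undefined && context.recentCallCount >= REPEAT_CALL_THRESHOLD;

  if (call.disposition === "escalate" || repeatOnOpenCase) {
    return { workflow: "escalation", callId: call.callId, context };
  }
  if (call.result === "missed") {
    return { workflow: "follow_up", callId: call.callId, context };
  }
  return null;
}
```

Escalation is checked first so that a missed call from a repeat caller with an open case is not downgraded to a routine follow-up.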
