# Zoom Phone Common Issues

## Smart Embed event listener gets nothing

Checks:
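- The iframe is loaded from `https://applications.zoom.us`.
- The `onZoomPhoneIframeApiReady` sequence is respected (nothing is sent to the iframe before it is ready).
- `postMessage` origin checks accept the iframe's origin instead of discarding its events.
- Approved domains are configured in the Zoom Phone Smart Embed app settings.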
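
An origin check that is too strict drops every event silently. A minimal sketch of a listener that reports rejected origins, assuming Smart Embed events arrive from the iframe origin listed above; `createEmbedListener`, `EmbedMessage`, and both callbacks are hypothetical names, not part of a Zoom SDK.

```typescript
// Assumption: events come from the same origin the iframe is loaded from.
const ZOOM_EMBED_ORIGIN = "https://applications.zoom.us";

// Hypothetical type: the two MessageEvent fields this listener reads.
interface EmbedMessage {
  origin: string;
  data: unknown;
}

// Hypothetical helper: forwards trusted messages and reports the rest.
function createEmbedListener(
  onEvent: (data: unknown) => void,
  onRejected: (senderOrigin: string) => void,
): (event: EmbedMessage) => void {
  return (event) => {
    // Exact match: an origin is scheme + host + port, with no path or trailing slash.
    if (event.origin !== ZOOM_EMBED_ORIGIN) {
      onRejected(event.origin);
      return;
    }
    onEvent(event.data);
  };
}
```

In the browser, pass the returned function to `window.addEventListener("message", ...)` and log from `onRejected`. Comparing `event.origin` against the full iframe URL never matches, because the origin carries no path.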

## OAuth works but API calls fail (401/403)

Checks:
- Required scopes are present, and the app was re-authorized after they were added.
- The access token has not expired, and the refresh flow works.
- The correct app type and account context are used.
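
The scope and expiry checks can be run locally before blaming the endpoint. A minimal sketch, assuming you store the granted scopes as a space-delimited string (the OAuth 2.0 convention) along with an absolute expiry time; `StoredToken`, `diagnoseToken`, and their fields are hypothetical.

```typescript
// Hypothetical shape of a token record saved after the OAuth exchange.
interface StoredToken {
  scope: string; // Assumption: space-delimited list of granted scopes.
  expiresAtMs: number; // Assumption: absolute expiry in epoch milliseconds.
}

interface TokenDiagnosis {
  expired: boolean;
  missingScopes: string[];
}

// Hypothetical helper: separates "refresh the token" from "re-authorize the app".
function diagnoseToken(
  token: StoredToken,
  requiredScopes: string[],
  nowMs: number,
): TokenDiagnosis {
  const granted = token.scope.split(" ").filter((s) => s.length > 0);
  return {
    expired: nowMs >= token.expiresAtMs,
    // Required scopes that do not appear in the granted list.
    missingScopes: requiredScopes.filter((s) => granted.indexOf(s) === -1),
  };
}
```

An expired token points at the refresh flow, while a non-empty `missingScopes` points at re-authorization. If both look clean, the app type or account context is the remaining suspect.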

## Data fields missing after migration

Checks:
- Code no longer expects only the old fields (`call_logs`, `call_path`).
- Endpoint paths no longer point to legacy call log URLs.
- The webhook processor supports `call_element_id` fields.
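
One way to narrow this down is to inspect which field names a captured response or webhook body actually contains. A minimal sketch that uses only the field names listed above and assumes nothing about where they are nested; `hasKey` and `auditPayload` are hypothetical helpers.

```typescript
// Old field names from the checklist; extend the list for your integration.
const LEGACY_FIELDS = ["call_logs", "call_path"];

// Hypothetical helper: searches parsed JSON for a key at any depth.
function hasKey(value: unknown, key: string): boolean {
  if (Array.isArray(value)) {
    return value.some((item) => hasKey(item, key));
  }
  if (value !== null && typeof value === "object") {
    const record = value as Record<string, unknown>;
    return Object.keys(record).some((k) => k === key || hasKey(record[k], key));
  }
  return false;
}

// Hypothetical helper: reports which old and new field names are present.
function auditPayload(payload: unknown): {
  legacyFields: string[];
  hasCallElementId: boolean;
} {
  return {
    legacyFields: LEGACY_FIELDS.filter((field) => hasKey(payload, field)),
    hasCallElementId: hasKey(payload, "call_element_id"),
  };
}
```

A payload with `call_element_id` and no legacy fields suggests the parsing code needs updating. A payload with only legacy fields suggests the request may still target a legacy URL.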

## URI launch inconsistencies

Checks:
- The Zoom client is installed and signed in.
- The scheme is valid (`callto:`, `tel:`, `zoomphonecall://`, `zoomphonesms://`).
- Platform caveats are handled: on Android, the docs explicitly note that `zoomphonecall` and `tel` are unsupported due to system limitations.
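
The scheme and platform checks can live in one place so that unsupported links are never rendered. A minimal sketch, assuming the phone number is appended directly to the scheme prefix (confirm the exact URI format in the Zoom docs); `buildLaunchUri` and the platform labels are hypothetical.

```typescript
type LaunchScheme = "callto:" | "tel:" | "zoomphonecall://" | "zoomphonesms://";

// Hypothetical labels: only Android needs special handling in this sketch.
type ClientPlatform = "android" | "other";

// Schemes the Android caveat rules out.
const UNSUPPORTED_ON_ANDROID: LaunchScheme[] = ["tel:", "zoomphonecall://"];

// Hypothetical helper: returns null when the scheme is unsupported on the platform.
function buildLaunchUri(
  scheme: LaunchScheme,
  phoneNumber: string,
  platform: ClientPlatform,
): string | null {
  if (platform === "android" && UNSUPPORTED_ON_ANDROID.indexOf(scheme) !== -1) {
    return null;
  }
  // Assumption: the number follows the scheme prefix with no extra parameters.
  return scheme + phoneNumber;
}
```

Returning `null` lets the caller hide the link or offer another action instead of showing a link that does nothing.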

## Call handling API PATCH fails

Checks:
- `extensionId` refers to the correct target type.
- The payload's sub-setting matches the endpoint context.
- Phone numbers are in E.164 format where required.
- Enum and action values are valid for the current API version.
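
The number format and enum checks can be validated before the request is sent. A minimal sketch: `PatchDraft`, its fields, and `validatePatch` are hypothetical and do not mirror the real request body, and the allowed action values are assumed to come from the current API reference.

```typescript
// E.164 shape: "+", a non-zero first digit, and at most 15 digits in total.
// This checks format only, not whether the number is assigned.
const E164_PATTERN = /^\+[1-9]\d{1,14}$/;

// Hypothetical draft object, not the actual API payload.
interface PatchDraft {
  phoneNumbers: string[];
  action: number;
}

// Hypothetical helper: returns one message per problem, or an empty array.
function validatePatch(draft: PatchDraft, allowedActions: number[]): string[] {
  const problems = draft.phoneNumbers
    .filter((n) => !E164_PATTERN.test(n))
    .map((n) => `Not E.164: ${n}`);
  // Assumption: actions are numeric enums supplied by the caller.
  if (allowedActions.indexOf(draft.action) === -1) {
    problems.push(`Unknown action: ${draft.action}`);
  }
  return problems;
}
```

Passing the allowed values in as an argument keeps the validator independent of any single API version.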
