---
name: plan-zoom-integration
description: Turn a Zoom integration idea into an implementation plan with architecture, auth, and delivery milestones. Use when you need a practical build plan, phased delivery sequence, risk list, and next-step recommendation.
argument-hint: "<what you want to build>"
user-invocable: false
---

# /plan-zoom-integration

> If you see unfamiliar placeholders or need to check which tools are connected, see [CONNECTORS.md](../../CONNECTORS.md).

Create a practical build plan for a Zoom integration or app.

## Usage

```text
/plan-zoom-integration $ARGUMENTS
```

## Workflow

1. Capture the target user flow and success criteria.
2. Choose the Zoom surface that fits that flow (for example, the REST API, Meeting SDK, or Video SDK) and any supporting services.
3. Define auth requirements, scopes, and account assumptions (such as plan level and admin access).
4. Break implementation into phases: prototype, core integration, reliability, and launch.
5. Call out the hard risks that apply early: OAuth setup, webhook verification, SDK environment limits, Zoom App Marketplace review, and MCP client constraints.
6. End with the smallest deliverable that proves the architecture.
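
Webhook verification, one of the risks in step 5, is small enough to prove during the prototype phase. Here is a minimal sketch, assuming Zoom's HMAC-SHA256 scheme: the `x-zm-signature` header carries `v0=` plus the hex digest of `v0:{timestamp}:{raw body}`, the `x-zm-request-timestamp` header is in Unix seconds, and an `endpoint.url_validation` event expects `plainToken` and `encryptedToken` in the response. The function names and the 300-second freshness window are hypothetical; confirm the format against the current Zoom webhook documentation.

```python
import hashlib
import hmac
import time


def _hmac_hex(secret: str, message: bytes) -> str:
    """Return the hex HMAC-SHA256 digest of message, keyed by the secret token."""
    return hmac.new(secret.encode(), message, hashlib.sha256).hexdigest()


def verify_webhook(secret, timestamp, raw_body, signature, now=None, max_age_s=300):
    """Hypothetical helper: return True only for a fresh, correctly signed request."""
    now = time.time() if now is None else now
    try:
        sent_at = int(timestamp)  # Assumption: the header holds Unix seconds.
    except ValueError:
        return False
    # Assumption: a 300-second window is enough to limit replayed requests.
    if abs(now - sent_at) > max_age_s:
        return False
    # Assumption: the signed message is "v0:{timestamp}:{raw body}".
    message = b"v0:" + timestamp.encode() + b":" + raw_body
    expected = "v0=" + _hmac_hex(secret, message)
    # Constant-time comparison avoids leaking the digest through timing.
    return hmac.compare_digest(expected.encode(), signature.encode())


def url_validation_response(secret, plain_token):
    """Hypothetical helper: build the assumed endpoint.url_validation reply body."""
    return {
        "plainToken": plain_token,
        "encryptedToken": _hmac_hex(secret, plain_token.encode()),
    }
```

The sketch signs the raw request bytes rather than re-serialized JSON, because re-serializing can change whitespace or key order and break the match.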

## Output

- Architecture summary
- Zoom products and APIs required
- Auth and scope checklist
- Delivery phases
- Risks, open questions, and immediate next action
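
One way to keep the auth and scope checklist testable is to map each planned feature to the scopes it needs and compare that map with what the token grants. This is a minimal sketch, assuming the granted scopes arrive as a space-delimited string (the OAuth 2.0 convention). The feature names, `placeholder:` scope strings, and `missing_scopes` helper are hypothetical, not real Zoom scope names.

```python
# Hypothetical checklist: replace these placeholders with real Zoom scope names.
REQUIRED_SCOPES = {
    "list meetings": {"placeholder:meeting_read"},
    "download recordings": {"placeholder:meeting_read", "placeholder:recording_read"},
}


def missing_scopes(required, granted):
    """Hypothetical helper: map each blocked feature to its sorted missing scopes."""
    # Assumption: granted is a space-delimited OAuth 2.0 scope string.
    granted_set = set(granted.split())
    # Keep only features with at least one scope absent from the grant.
    return {
        feature: sorted(scopes - granted_set)
        for feature, scopes in required.items()
        if scopes - granted_set
    }


print(missing_scopes(REQUIRED_SCOPES, "placeholder:meeting_read"))
# {'download recordings': ['placeholder:recording_read']}
```

The comparison is an exact string match, so a broader scope is not treated as covering a narrower one. Any non-empty result belongs in the plan's risks and open questions.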

## Related Skills

- [start](../start/SKILL.md)
- [setup-zoom-oauth](../setup-zoom-oauth/SKILL.md)
- [build-zoom-meeting-app](../build-zoom-meeting-app/SKILL.md)
- [build-zoom-bot](../build-zoom-bot/SKILL.md)
