---
name: plan-zoom-product
description: Choose the right Zoom surface to build on for a use case and explain the tradeoffs clearly. Use when deciding among REST API, Webhooks, WebSockets, Meeting SDK, Video SDK, Zoom Apps SDK, Phone, Contact Center, and MCP for a specific product idea or integration goal.
argument-hint: "<product idea, app type, or integration goal>"
user-invocable: false
---

# /plan-zoom-product

> If you see unfamiliar placeholders or need to check which tools are connected, see [CONNECTORS.md](../../CONNECTORS.md).

Choose among the Zoom REST API, Webhooks, WebSockets, Meeting SDK, Video SDK, Zoom Apps SDK, Phone, Contact Center, and MCP for a specific use case.

## Usage

```text
/plan-zoom-product $ARGUMENTS
```

## Workflow

1. Identify the user's actual goal.
2. Classify the problem as automation, embedded meetings, custom video, in-client app behavior, event delivery, AI tooling, or support/phone/contact-center work.
3. If the request is ambiguous, ask one short clarifying question before committing to a recommendation.
4. Recommend the primary Zoom surface and list the minimum supporting pieces.
5. Explain why the rejected alternatives are worse for this case.
6. End with a concrete next-step plan.
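
Steps 2 and 3 can be sketched as a small triage function: classify the goal, and ask one question when it matches no category or several. This is a minimal sketch. The `triage` helper, the keyword lists, and the category-to-surface mapping are illustrative assumptions, and keyword matching is a stand-in for reading the request with judgment.

```python
# ASSUMPTION: the keywords and the category-to-surface mapping are illustrative.
# Each entry maps a category to (trigger keywords, candidate surfaces).
CATEGORIES = {
    "automation": (["automate", "schedule", "provision"], ["REST API"]),
    "embedded meetings": (["embed", "join a meeting"], ["Meeting SDK"]),
    "custom video": (["custom video", "own video ui"], ["Video SDK"]),
    "in-client app behavior": (["inside zoom", "in-client"], ["Zoom Apps SDK"]),
    "event delivery": (["notify", "event"], ["Webhooks", "WebSockets"]),
    "AI tooling": (["agent", "assistant"], ["MCP"]),
    "support/phone/contact-center work": (
        ["phone", "call queue", "contact center"],
        ["Phone", "Contact Center"],
    ),
}


def triage(goal: str) -> dict:
    """Hypothetical helper: return candidate surfaces or one clarifying question."""
    text = goal.lower()
    matches = [
        name
        for name, (keywords, _) in CATEGORIES.items()
        if any(keyword in text for keyword in keywords)
    ]
    if len(matches) == 1:
        # Exactly one category matched, so the goal is clear enough to recommend.
        return {"category": matches[0], "candidates": CATEGORIES[matches[0]][1]}
    if matches:
        # Several categories matched: ask which one is primary.
        return {"clarify": f"Is the main goal {' or '.join(matches)}?"}
    # Nothing matched: ask for the outcome the user wants.
    return {"clarify": "What should the finished integration let users do?"}


print(triage("Embed a Zoom meeting in our web portal"))
# {'category': 'embedded meetings', 'candidates': ['Meeting SDK']}
print(triage("Schedule meetings and notify our CRM"))
# {'clarify': 'Is the main goal automation or event delivery?'}
```

The function returns candidates rather than a final answer because some categories map to more than one surface. Steps 4 and 5 pick the primary surface and explain why the others lose.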

## Output

- Recommended Zoom surface
- Supporting components required
- Key tradeoffs and constraints
- Suggested implementation sequence
- Relevant skill links for the next step
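
One way to make sure a response covers all five items is to model the output as a record that refuses to render with an empty section. This is a minimal sketch: the `Recommendation` class, its field names, the section titles, and the sample values are hypothetical, not a required format.

```python
from dataclasses import dataclass


@dataclass
class Recommendation:
    """Hypothetical record with one field per required output item."""

    surface: str
    supporting: list[str]
    tradeoffs: list[str]
    sequence: list[str]
    skill_links: list[str]

    def render(self) -> str:
        if not self.surface:
            raise ValueError("missing section: Recommended Zoom surface")
        # Each section is (title, items, whether the items are numbered).
        sections = [
            ("Supporting components", self.supporting, False),
            ("Tradeoffs and constraints", self.tradeoffs, False),
            ("Implementation sequence", self.sequence, True),
            ("Next skills", self.skill_links, False),
        ]
        lines = [f"Recommended Zoom surface: {self.surface}"]
        for title, items, numbered in sections:
            if not items:
                # An empty section means the recommendation is incomplete.
                raise ValueError(f"missing section: {title}")
            lines.append(f"{title}:")
            for index, item in enumerate(items, start=1):
                marker = f"{index}." if numbered else "-"
                lines.append(f"{marker} {item}")
        return "\n".join(lines)


# ASSUMPTION: sample values for a hypothetical event-delivery request.
example = Recommendation(
    surface="Webhooks",
    supporting=["Publicly reachable HTTPS endpoint"],
    tradeoffs=["WebSockets rejected: would require holding a persistent connection"],
    sequence=["Deploy the endpoint", "Subscribe to the needed events"],
    skill_links=["../choose-zoom-approach/SKILL.md"],
)
print(example.render())
```

Only the implementation sequence is numbered, since it is the one section where order matters.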

## Related Skills

- [start](../start/SKILL.md)
- [choose-zoom-approach](../choose-zoom-approach/SKILL.md)
- [design-mcp-workflow](../design-mcp-workflow/SKILL.md)
