# Probe SDK 5-Minute Preflight Runbook

Run through this checklist before starting deep debugging.

## Skill Doc Standard Note

- The skill entrypoint is `SKILL.md`.
- This runbook is a recommended operational convention, not a required skill file.
- API and option names can change between versions; validate them against the current Probe SDK reference.

## 1) Confirm Integration Surface

- Confirm this is a web diagnostics use case, not a runtime for joining meetings or sessions.
- Confirm whether you need only device checks, only network checks, or full diagnostics.
- Confirm which renderer and target you will use (`video-tag` or a canvas-based renderer).
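
These decisions can be encoded up front so a mismatch fails before any SDK call. A minimal sketch: `planPreflight`, the scope names, the `canvas` renderer label, and the scope-to-step mapping are all hypothetical, and it assumes network-only checks need no device steps.

```javascript
// Assumption: this scope-to-step mapping is illustrative, not an SDK contract.
const DEVICE_STEPS = [
  "requestMediaDevicePermission",
  "requestMediaDevices",
  "diagnoseAudio",
  "diagnoseVideo",
];
const NETWORK_STEPS = ["startToDiagnose"];
const STEPS_BY_SCOPE = {
  devices: DEVICE_STEPS,
  network: NETWORK_STEPS,
  full: [...DEVICE_STEPS, ...NETWORK_STEPS],
};

// Hypothetical: "canvas" stands in for whichever canvas-based renderer you use.
// Element.tagName is uppercase for HTML elements in HTML documents.
const TAG_BY_RENDERER = { "video-tag": "VIDEO", canvas: "CANVAS" };

// Hypothetical helper: returns the steps to run, or throws on a bad setup.
function planPreflight({ scope, renderer, target }) {
  const steps = STEPS_BY_SCOPE[scope];
  if (!steps) throw new Error(`Unknown scope: ${scope}`);

  // The renderer/target pair only matters when video is diagnosed.
  if (steps.includes("diagnoseVideo")) {
    const expectedTag = TAG_BY_RENDERER[renderer];
    if (!expectedTag || target?.tagName !== expectedTag) {
      throw new Error(`Renderer "${renderer}" does not match its target`);
    }
  }
  return steps;
}
```

The tag check covers DOM elements only; an `OffscreenCanvas` target has no `tagName` and would need its own check.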

## 2) Confirm Required Inputs

- No Zoom Marketplace credentials are required for core Probe SDK diagnostics.
- Device IDs are required to diagnose a specific audio input, audio output, or camera.
- For comprehensive network diagnostics, confirm whether you override the optional JS/WASM URLs and, if so, that the overrides are correct.
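
One way to verify the device IDs before diagnosing is sketched here. It assumes the device list follows the browser's `MediaDeviceInfo` shape (`kind`, `deviceId`); `resolveDeviceIds` and `preferred` are hypothetical names.

```javascript
// Standard MediaDeviceInfo.kind values: microphone, speaker, camera.
const REQUIRED_KINDS = ["audioinput", "audiooutput", "videoinput"];

// Hypothetical helper. Assumption: each device has { kind, deviceId }.
function resolveDeviceIds(devices, preferred = {}) {
  const ids = {};
  const missing = [];
  for (const kind of REQUIRED_KINDS) {
    // Skip empty IDs, which browsers may report before permission is granted.
    const candidates = devices.filter((d) => d.kind === kind && d.deviceId);
    // Use the preferred device if it is still present, else the first one.
    const match =
      candidates.find((d) => d.deviceId === preferred[kind]) ?? candidates[0];
    if (match) ids[kind] = match.deviceId;
    else missing.push(kind);
  }
  return { ids, missing };
}
```

A non-empty `missing` list tells you which diagnostic to skip or investigate first.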

## 3) Confirm Lifecycle Order

1. `requestMediaDevicePermission()`.
2. `requestMediaDevices()`.
3. `diagnoseAudio(...)` / `diagnoseVideo(...)`.
4. `startToDiagnose(jsUrl, wasmUrl, config, statsListener)`.
5. The matching `stopToDiagnose*` calls and `cleanup()` on exit.
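
The order above can be sketched as a single function. `prober` is the SDK object exposing these methods, the permission and device calls report failure in an `error` field on the returned value, and `startToDiagnose` resolves with the final report. `runDiagnostics` and the `plan` members `permissionArgs`, `audioArgs`, `videoArgs`, `onReport`, and `stopAll` are hypothetical; they keep version-specific arguments in the caller's hands.

```javascript
// Hypothetical wrapper.
async function runDiagnostics(prober, plan, statsListener) {
  try {
    // Steps 1-2: ask for permission first, then enumerate devices.
    const permission = await prober.requestMediaDevicePermission(...plan.permissionArgs);
    if (permission.error) throw permission.error;
    const devices = await prober.requestMediaDevices();
    if (devices.error) throw devices.error;

    // Step 3: the caller builds the arguments from the enumerated devices.
    await prober.diagnoseAudio(...plan.audioArgs(devices));
    await prober.diagnoseVideo(...plan.videoArgs(devices));

    // Step 4: resolves with the final report.
    const report = await prober.startToDiagnose(
      plan.jsUrl,
      plan.wasmUrl,
      plan.config,
      statsListener
    );
    await plan.onReport(report); // hand off the report before teardown
  } finally {
    // Step 5: runs on success and on failure.
    try {
      await plan.stopAll(prober); // wraps the stopToDiagnose* calls you need
    } finally {
      prober.cleanup(); // runs even if a stop call throws
    }
  }
}
```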

## 4) Confirm Event/State Handling

- Manage the stream lifecycle explicitly: release streams with `releaseMediaStream`.
- Keep the stats callback lightweight so it does not block the UI thread.
- Persist a snapshot of the final report before cleanup.
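
A minimal sketch of all three rules, using a fixed-size ring buffer for stats. It assumes `releaseMediaStream` takes the stream as its argument, the report is JSON-serializable, and `storage` has a `setItem` method like `sessionStorage`. `createStatsBuffer`, `finishSession`, and the `probe-report` key are hypothetical.

```javascript
// Hypothetical ring buffer: constant work per callback, bounded memory.
function createStatsBuffer(capacity = 100) {
  const samples = new Array(capacity);
  let count = 0;
  return {
    // Pass this as statsListener; it only stores the sample.
    listener(stats) {
      samples[count % capacity] = stats;
      count += 1;
    },
    // Returns the retained samples, oldest first.
    snapshot() {
      const start = Math.max(0, count - capacity);
      return Array.from(
        { length: count - start },
        (_, i) => samples[(start + i) % capacity]
      );
    },
  };
}

// Hypothetical teardown: persist first, then release and clean up.
async function finishSession(prober, { stream, report, storage }) {
  try {
    // Assumption: the report is JSON-serializable.
    storage.setItem("probe-report", JSON.stringify(report));
  } finally {
    // Assumption: releaseMediaStream accepts the stream to release.
    if (stream) await prober.releaseMediaStream(stream);
    await prober.cleanup();
  }
}
```

Rendering code can read `snapshot()` on its own timer, so UI work stays out of the stats callback.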

## 5) Confirm Cleanup + Upgrade Posture

- Always stop active diagnostics before page unload or navigation.
- After each SDK upgrade, re-check renderer option names and report field names.
- Re-check browser compatibility assumptions against the current docs.
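
One way to cover both unload and in-app navigation is a run-once teardown bound to the browser's `pagehide` event. A sketch under that assumption: `registerTeardown` is hypothetical, and `teardown` stands for your own stop and `cleanup()` calls.

```javascript
// Hypothetical helper. `target` is `window` in the browser.
function registerTeardown(target, teardown) {
  let done = false;
  const runOnce = () => {
    if (done) return; // guard against a second stop/cleanup
    done = true;
    target.removeEventListener("pagehide", runOnce);
    teardown();
  };
  target.addEventListener("pagehide", runOnce);
  return runOnce; // call this directly on in-app navigation
}
```

Client-side route changes do not fire `pagehide`, so call the returned function when leaving the view. The browser does not wait for promises in a `pagehide` handler, so treat that path as best effort.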

## 6) Quick Probes

- The permission prompt appears and resolves as expected.
- The device list includes the expected microphone, speaker, and camera.
- The video diagnostic renders to the selected target.
- The network diagnostic emits stats and a final report.
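
The network probe is the easiest one to automate. A minimal sketch, assuming `prober` exposes `startToDiagnose` and that it resolves with the final report; `probeNetwork` and `timeoutMs` are hypothetical and separate from any timeout in `config`.

```javascript
// Hypothetical probe: passes only if stats arrived and a report came back in time.
async function probeNetwork(prober, { jsUrl, wasmUrl, config }, timeoutMs) {
  let statsCount = 0;
  let timer;
  // Resolves with null if the diagnostic has not finished by the deadline.
  const deadline = new Promise((resolve) => {
    timer = setTimeout(resolve, timeoutMs, null);
  });
  try {
    // Assumption: startToDiagnose resolves with the final report.
    const report = await Promise.race([
      prober.startToDiagnose(jsUrl, wasmUrl, config, () => {
        statsCount += 1;
      }),
      deadline,
    ]);
    return { passed: statsCount > 0 && report != null, statsCount, report };
  } finally {
    clearTimeout(timer);
  }
}
```

Hitting the deadline does not cancel the diagnostic, so the usual stop and cleanup calls are still needed.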

## 7) Fast Decision Tree

- Media diagnostics do not run -> permissions denied or insecure context.
- Video diagnostics fail -> renderer/target mismatch or unsupported renderer type.
- Network diagnostic does not complete -> timeout, or a domain or config mismatch.
- Report schema mismatch -> version drift between the docs and the installed package.
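
The decision tree can be sketched as a triage function. `triage` and its input fields are hypothetical. It takes the value of `window.isSecureContext`, the `error` value returned by `requestMediaDevicePermission()` as `permissionError`, and an `expectedFields` list of the report fields your own code reads.

```javascript
// Hypothetical helper: maps observed symptoms to likely causes.
function triage({
  isSecureContext,
  permissionError,
  videoFailed,
  networkStarted,
  report,
  expectedFields = [],
}) {
  const causes = [];

  // Rule out media access first: it also explains a failed video check.
  if (!isSecureContext) {
    causes.push("insecure context");
  } else if (permissionError) {
    causes.push("permissions denied");
  } else if (videoFailed) {
    causes.push("renderer/target mismatch or unsupported renderer type");
  }

  if (report) {
    // Fields your code expects but the installed version did not return.
    const missing = expectedFields.filter((field) => !(field in report));
    if (missing.length > 0) {
      causes.push(`version drift (missing: ${missing.join(", ")})`);
    }
  } else if (networkStarted) {
    causes.push("timeout, domain, or config mismatch");
  }
  return causes;
}
```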

## 8) Source Checkpoints

### Official docs

- https://developers.zoom.us/docs/probe-sdk/
- https://marketplacefront.zoom.us/sdk/probe/index.html

### Raw docs in repo

- `tools/zoom-crawler/raw-docs/developers.zoom.us/docs/probe-sdk/`
- `tools/zoom-crawler/raw-docs/marketplacefront.zoom.us/sdk/probe/`
