---
name: probe-sdk
description: "Reference skill for Zoom Probe SDK. Use after routing to a preflight workflow when testing browser compatibility, media permissions, audio or video diagnostics, and network readiness before users join."
user-invocable: false
triggers:
  - "probe sdk"
  - "zoom probe"
  - "@zoom/probesdk"
  - "media diagnostics"
  - "network diagnostic"
  - "preflight check"
  - "diagnose audio video"
  - "browser compatibility diagnostics"
  - "diagnostic report"
---

# Zoom Probe SDK

Background reference for running preflight diagnostics on a user's device, browser, and network before a meeting or session workflow starts.

Official docs:
- https://developers.zoom.us/docs/probe-sdk/
- https://marketplacefront.zoom.us/sdk/probe/index.html

Reference sample:
- https://github.com/zoom/probesdk-web

## Routing Guardrail

- Use Probe SDK when the user needs client-side diagnostics and readiness scoring (device, network, and browser capability). It does not join meetings or sessions.
- If the user needs embedded meeting flows, route to [../meeting-sdk/SKILL.md](../meeting-sdk/SKILL.md).
- If the user needs a custom real-time session UX, route to [../video-sdk/SKILL.md](../video-sdk/SKILL.md).
- If the user needs backend orchestration of events or APIs, chain with [../rivet-sdk/SKILL.md](../rivet-sdk/SKILL.md), [../oauth/SKILL.md](../oauth/SKILL.md), and [../rest-api/SKILL.md](../rest-api/SKILL.md).
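
The guardrail can be read as a lookup from user need to skill. A minimal sketch, assuming requests have already been classified: the `Need` labels, `ROUTES`, and `routeSkills` are hypothetical, and only the skill names come from the list above.

```typescript
// Hypothetical need labels, one per guardrail bullet; not part of any Zoom API.
type Need = "diagnostics" | "embedded-meeting" | "custom-session" | "backend";

// Each need maps to the skill directories named in the guardrail.
const ROUTES: Record<Need, string[]> = {
  "diagnostics": ["probe-sdk"],
  "embedded-meeting": ["meeting-sdk"],
  "custom-session": ["video-sdk"],
  "backend": ["rivet-sdk", "oauth", "rest-api"],
};

// Hypothetical helper: returns the skills to load in request order, without duplicates.
function routeSkills(needs: Need[]): string[] {
  const skills: string[] = [];
  for (const need of needs) {
    for (const skill of ROUTES[need]) {
      if (skills.indexOf(skill) === -1) skills.push(skill);
    }
  }
  return skills;
}
```

A request such as "check the user's setup, then join an embedded meeting" carries two needs, so it would load `probe-sdk` followed by `meeting-sdk`.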

## Quick Links

Start here:
1. [probe-sdk.md](probe-sdk.md)
2. [concepts/architecture-and-lifecycle.md](concepts/architecture-and-lifecycle.md)
3. [scenarios/high-level-scenarios.md](scenarios/high-level-scenarios.md)
4. [examples/diagnostic-page-pattern.md](examples/diagnostic-page-pattern.md)
5. [examples/comprehensive-network-pattern.md](examples/comprehensive-network-pattern.md)
6. [references/probe-reference-map.md](references/probe-reference-map.md)
7. [references/environment-variables.md](references/environment-variables.md)
8. [references/versioning-and-compatibility.md](references/versioning-and-compatibility.md)
9. [references/samples-validation.md](references/samples-validation.md)
10. [references/source-map.md](references/source-map.md)
11. [troubleshooting/common-issues.md](troubleshooting/common-issues.md)
12. [RUNBOOK.md](RUNBOOK.md)

## Common Lifecycle Pattern

1. Initialize `Prober` and `Reporter`.
2. Request media permissions, then enumerate devices.
3. Run targeted diagnostics (`diagnoseAudio`, `diagnoseVideo`).
4. Run the comprehensive network diagnostic (`startToDiagnose`) and stream its stats to the UI.
5. Produce the final report and apply readiness gates.
6. Stop diagnostics and clean up (`stopToDiagnose`, `stopToDiagnoseVideo`, `releaseMediaStream`, `cleanup`).
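
Steps 2 through 6 can be sketched as one function whose teardown always runs. This is a minimal sketch against a `ProbeAdapter` that an app would write around an initialized `Prober`. `ProbeAdapter` and its methods, `PreflightResult`, and `runPreflight` are the app's own names; the comment on each adapter method names the Probe SDK call it wraps, and the adapter turns each result into the app's own pass/fail value.

```typescript
// App-side wrapper; each comment names the Probe SDK call the method wraps.
interface ProbeAdapter {
  requestPermissions(): Promise<boolean>; // requestMediaDevicePermission({ audio: true, video: true })
  listDevices(): Promise<string[]>; // requestMediaDevices()
  checkAudio(): Promise<boolean>; // diagnoseAudio(inputConstraints, outputConstraints, duration)
  checkVideo(): Promise<boolean>; // diagnoseVideo(constraints, { rendererType, target })
  checkNetwork(onStats: (stats: unknown) => void): Promise<boolean>; // startToDiagnose(jsUrl, wasmUrl, config, statsListener)
  stopNetworkCheck(): Promise<void>; // stopToDiagnose()
  stopVideoCheck(): Promise<void>; // stopToDiagnoseVideo(stream?)
  releaseStream(): Promise<void>; // releaseMediaStream(stream)
  dispose(): Promise<void>; // cleanup()
}

// App-side result shape: `failed` names every check that did not pass.
interface PreflightResult {
  ready: boolean;
  failed: string[];
}

async function runPreflight(
  probe: ProbeAdapter,
  onStats: (stats: unknown) => void,
): Promise<PreflightResult> {
  try {
    // Step 2: this sketch stops early when media access is denied.
    if (!(await probe.requestPermissions())) {
      return { ready: false, failed: ["permissions"] };
    }
    const failed: string[] = [];
    if ((await probe.listDevices()).length === 0) failed.push("devices");

    // Step 3: targeted media checks.
    if (!(await probe.checkAudio())) failed.push("audio");
    if (!(await probe.checkVideo())) failed.push("video");

    // Step 4: network check, forwarding live stats to the UI callback.
    if (!(await probe.checkNetwork(onStats))) failed.push("network");

    // Step 5: this app's gate policy is "every check must pass".
    return { ready: failed.length === 0, failed };
  } finally {
    // Step 6: attempt every teardown call even if an earlier one throws.
    const teardown = [
      () => probe.stopNetworkCheck(),
      () => probe.stopVideoCheck(),
      () => probe.releaseStream(),
      () => probe.dispose(),
    ];
    for (const step of teardown) {
      try {
        await step();
      } catch (err) {
        console.warn("teardown step failed", err);
      }
    }
  }
}
```

Keeping teardown in `finally` means the release calls still run after an early return or an exception, so a later join step is less likely to find the camera or microphone still held by the diagnostics page.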

## High-Level Scenarios

- Pre-join diagnostics page shown before the Meeting SDK join action.
- Support workflow that captures a structured report for customer troubleshooting.
- Device certification flow for kiosks or other controlled endpoints.
- Browser capability gating that enables advanced media features only where they are supported.

See [scenarios/high-level-scenarios.md](scenarios/high-level-scenarios.md) for details.
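
The capability-gating scenario amounts to comparing what each feature requires with what the diagnostics found. A minimal sketch, assuming the app has already translated its results into a set of capability flags; the flag names, feature names, requirements table, and `gateFeatures` are all hypothetical and do not reflect Zoom's actual feature requirements.

```typescript
// Hypothetical capability flags derived from browser diagnostics.
type Capability = "webassembly" | "webgl2" | "sharedArrayBuffer";

// Hypothetical policy table: feature name to the capabilities it needs.
const REQUIREMENTS: Record<string, Capability[]> = {
  basicVideo: ["webassembly"],
  advancedEffects: ["webassembly", "webgl2", "sharedArrayBuffer"],
};

interface GateResult {
  enabled: string[];
  missing: Record<string, Capability[]>; // why each disabled feature is off
}

// Hypothetical helper: enables a feature only when all its requirements are met.
function gateFeatures(supported: Set<Capability>): GateResult {
  const result: GateResult = { enabled: [], missing: {} };
  for (const feature of Object.keys(REQUIREMENTS)) {
    const absent = REQUIREMENTS[feature].filter((cap) => !supported.has(cap));
    if (absent.length === 0) {
      result.enabled.push(feature);
    } else {
      result.missing[feature] = absent;
    }
  }
  return result;
}
```

Returning the `missing` map instead of a bare boolean also helps the support scenario, because the reason a feature was disabled can go straight into the structured report.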

## Chaining

- Meeting pre-join gate: [../meeting-sdk/web/SKILL.md](../meeting-sdk/web/SKILL.md)
- Video session readiness gate: [../video-sdk/web/SKILL.md](../video-sdk/web/SKILL.md)
- Telemetry/report ingestion backend: [../rivet-sdk/SKILL.md](../rivet-sdk/SKILL.md) + [../rest-api/SKILL.md](../rest-api/SKILL.md)
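
These chains can share one hand-off point: send the diagnostic summary to the backend, and join only if the readiness gate passes. A minimal sketch, assuming `join` wraps the Meeting SDK or Video SDK join call and `upload` posts to your own ingestion endpoint; `ProbeSummary`, `gateJoin`, `join`, and `upload` are hypothetical names.

```typescript
// Hypothetical summary the app builds from the final diagnostic report.
interface ProbeSummary {
  ready: boolean;
  failed: string[];
}

// Hypothetical helper: resolves to true only when the join was performed.
async function gateJoin(
  summary: ProbeSummary,
  join: () => Promise<void>, // assumed wrapper around the Meeting or Video SDK join
  upload: (body: string) => Promise<void>, // assumed POST to your backend
): Promise<boolean> {
  // Start the upload without awaiting it; a rejection is logged, not rethrown.
  upload(JSON.stringify(summary)).catch((err: unknown) => {
    console.warn("report upload failed", err);
  });

  if (!summary.ready) return false;
  await join();
  return true;
}
```

The upload starts before the gate check so that failed preflights are also recorded, and it is not awaited so that a slow or unavailable backend does not delay the join.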

## Environment Variables

- See [references/environment-variables.md](references/environment-variables.md) for the optional `.env` keys and where to find their values.

## Operations

- [RUNBOOK.md](RUNBOOK.md) - 5-minute preflight and debugging checklist.
