# Probe SDK Architecture and Lifecycle

## Purpose

Probe SDK answers one question before real-time media starts:
- `Can this user/device/network support an acceptable experience?`

## Architecture Model

```text
User Browser
  -> Probe SDK (Prober, Reporter)
     -> Media APIs (permissions/devices)
     -> Renderer path (video tag / WebGL / WebGL2 / WebGPU)
     -> Network probing runtime (JS/WASM + domain endpoint)
  -> Diagnostic stats stream + final report
  -> UI gating decision (allow join / warn / block)
```
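
The renderer branch of this model implies a choice between four paths. The minimal sketch below shows one way an app might pick a path with standard browser feature checks. The `pickRendererPath` helper, its string labels, and the preference order (WebGPU first, video tag last) are assumptions for illustration, not SDK behavior.

```javascript
// Hypothetical helper: picks a renderer path from browser capabilities.
// `env` is anything exposing `document` and `navigator` (normally `window`).
function pickRendererPath(env) {
  // Use a fresh canvas per check: once a canvas has a context of one type,
  // getContext() returns null for other types.
  const hasContext = (type) =>
    Boolean(env.document.createElement('canvas').getContext(type));

  // Assumed preference order; adjust it to the product's browser baseline.
  // `navigator.gpu` only shows the API is exposed, not that an adapter exists.
  if (env.navigator.gpu) return 'webgpu';
  if (hasContext('webgl2')) return 'webgl2';
  if (hasContext('webgl')) return 'webgl';
  return 'video-tag'; // fallback when no GPU-backed context is available
}
```

In a browser, call `pickRendererPath(window)` and map the returned label to the `rendererType` value your SDK version expects.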

## Lifecycle Workflow

1. Initialize
   - `const prober = new Prober()`
   - `const reporter = new Reporter()` (optional; use it for standalone feature/basic reports)

2. Permissions and devices
   - `requestMediaDevicePermission({ audio: true, video: true })`
   - `requestMediaDevices()`

3. Targeted diagnostics
   - `diagnoseAudio(inputConstraints, outputConstraints, duration)`
   - `diagnoseVideo(constraints, { rendererType, target })`

4. Comprehensive diagnostics
   - `startToDiagnose(jsUrl, wasmUrl, config, statsListener)`
   - Stream live stats through `statsListener` and wait for the final report payload.

5. Teardown and cleanup
   - `stopToDiagnose()` / `stopToDiagnoseVideo(stream?)`
   - `releaseMediaStream(stream)`
   - `cleanup()`
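
The steps above can be sketched as a single function that always reaches teardown, even when a diagnostic fails. The method names come from the workflow. The `runProbe` wrapper and the `opts` field names are this example's own.

```javascript
// Hypothetical wrapper around steps 2-5. `prober` is the instance from step 1.
async function runProbe(prober, opts) {
  let videoResult;
  let diagnoseInFlight = false;

  try {
    // Step 2: permissions and devices.
    const permission = await prober.requestMediaDevicePermission({ audio: true, video: true });
    if (permission.error) throw permission.error;
    const devices = await prober.requestMediaDevices();

    // Step 3: targeted diagnostics.
    const audio = await prober.diagnoseAudio(opts.audioInput, opts.audioOutput, opts.duration);
    videoResult = await prober.diagnoseVideo(opts.videoConstraints, {
      rendererType: opts.rendererType,
      target: opts.target,
    });

    // Step 4: live stats go to the listener; the final report is
    // the resolved value.
    diagnoseInFlight = true;
    const report = await prober.startToDiagnose(opts.jsUrl, opts.wasmUrl, opts.config, opts.onStats);
    diagnoseInFlight = false;

    return { devices, audio, video: videoResult, report };
  } finally {
    // Step 5: tear down only what was started.
    const teardown = [];
    if (diagnoseInFlight) teardown.push(() => prober.stopToDiagnose());
    if (videoResult) teardown.push(() => prober.stopToDiagnoseVideo());
    teardown.push(() => prober.cleanup());

    for (const step of teardown) {
      try {
        await step();
      } catch (err) {
        // Log and continue so one failing step does not skip the rest.
        console.warn('probe teardown step failed', err);
      }
    }
  }
}
```

Keeping teardown in `finally` means the teardown calls still run after a mid-run error, and passing `prober` in as an argument makes the flow easy to test with a stub.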

## Readiness Policy Calibration

- Keep the readiness policy product-specific and versioned (for example, `policy_version=2026-02`).
- Define explicit thresholds that map each network, audio, and video outcome to an output signal (`allow`, `warn`, `block`).
- Recalibrate the thresholds whenever you upgrade Probe SDK or change the browser support baseline.
- Log the policy version with each final report so support can reproduce decisions.
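
A minimal sketch of such a policy, assuming the app first reduces each diagnostic outcome to its own 0-100 score. The scores, the threshold values, the worst-signal-wins rule, and the `evaluateReadiness` helper are hypothetical placeholders, not SDK output or recommended values.

```javascript
// Hypothetical policy: all thresholds are placeholders to calibrate per product.
const READINESS_POLICY = {
  version: '2026-02',
  thresholds: {
    network: { warnBelow: 70, blockBelow: 40 },
    audio: { warnBelow: 70, blockBelow: 40 },
    video: { warnBelow: 60, blockBelow: 30 },
  },
};

const SEVERITY = ['allow', 'warn', 'block']; // ordered least to most severe

// `scores` holds app-derived 0-100 values keyed by signal name (assumption).
function evaluateReadiness(scores, policy) {
  const signals = {};
  for (const [name, { warnBelow, blockBelow }] of Object.entries(policy.thresholds)) {
    const score = scores[name];
    // Assumed fail-closed rule: a missing or non-numeric score blocks.
    if (!Number.isFinite(score) || score < blockBelow) signals[name] = 'block';
    else if (score < warnBelow) signals[name] = 'warn';
    else signals[name] = 'allow';
  }

  // The most severe per-signal result becomes the overall decision.
  const worst = Math.max(0, ...Object.values(signals).map((s) => SEVERITY.indexOf(s)));
  return { policy_version: policy.version, decision: SEVERITY[worst], signals };
}
```

With these placeholders, `evaluateReadiness({ network: 65, audio: 90, video: 80 }, READINESS_POLICY)` yields `warn`, because only the network score falls below its `warnBelow` threshold. The result carries `policy_version`, so it can be logged next to the final report as-is.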

## Data Model Notes

A typical final report includes:
- network diagnostic result
- basic info entries
- supported feature entries

Field naming may vary by version (`basicInfo` vs `basicInfoEntries`, `supportedFeatures` vs `featureEntries`), so version-aware adapters are recommended.
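
A minimal adapter sketch that accepts either naming variant and returns one stable shape for the rest of the app. The four entry field names come from the note above. The `normalizeReport` helper and its output keys are this example's own.

```javascript
// Hypothetical adapter: hides version-specific field names behind one shape.
function normalizeReport(report) {
  return {
    // Take whichever variant is present; fall back to an empty list.
    basicInfo: report.basicInfoEntries ?? report.basicInfo ?? [],
    features: report.featureEntries ?? report.supportedFeatures ?? [],
  };
}
```

Routing every report through one adapter confines a future field rename to a single function instead of every consumer of the report.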
