# Comprehensive Network Diagnostic Pattern

```javascript
import { Prober } from "@zoom/probesdk";

// Shared instance so stopEarlyAndCollect() can stop a run that is in progress.
const prober = new Prober();

export async function runComprehensiveDiagnostic() {
  const jsUrl = "";   // optional: URL of a custom-hosted prober.js
  const wasmUrl = ""; // optional: URL of a custom-hosted prober.wasm loader

  const config = {
    probeDuration: 120 * 1000, // 120 s, in milliseconds
    connectTimeout: 20 * 1000, // 20 s, in milliseconds
    domain: "zoom.us",
  };

  const statsHistory = [];

  // The callback receives real-time stats; the awaited value is the final report.
  const report = await prober.startToDiagnose(jsUrl, wasmUrl, config, (stats) => {
    statsHistory.push(stats);
  });

  return {
    report,
    statsHistory,
  };
}

export async function stopEarlyAndCollect() {
  const partial = await prober.stopToDiagnose();
  prober.cleanup();
  return partial;
}
```
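
The stats callback in this pattern only stores samples. To drive a live chart without doing rendering work inside the callback, one option is to buffer samples and draw them in batches on a timer. This is a minimal sketch: `createStatsBuffer`, `startChartLoop`, `render`, and the default limits are hypothetical and not part of `@zoom/probesdk`, and each sample is treated as opaque.

```javascript
// Hypothetical helper (not part of @zoom/probesdk): bounded buffer for stats samples.
function createStatsBuffer(maxSamples = 600) {
  const history = [];
  let pending = [];

  // Appends an item and drops the oldest one once the cap is exceeded.
  const pushBounded = (list, item) => {
    list.push(item);
    if (list.length > maxSamples) list.shift();
  };

  return {
    // Cheap enough to call from the stats callback: no rendering happens here.
    push(stats) {
      pushBounded(history, stats);
      pushBounded(pending, stats);
    },
    // Returns the samples received since the previous drain and clears them.
    drain() {
      const batch = pending;
      pending = [];
      return batch;
    },
    // Returns a copy of the retained history.
    snapshot() {
      return history.slice();
    },
  };
}

// Hypothetical helper: calls render(batch) on a timer; `render` is your chart code.
function startChartLoop(buffer, render, intervalMs = 500) {
  const flush = () => {
    const batch = buffer.drain();
    if (batch.length > 0) render(batch);
  };
  const timer = setInterval(flush, intervalMs);

  // The returned function stops the timer and renders any remaining samples.
  return () => {
    clearInterval(timer);
    flush();
  };
}
```

Pass `(stats) => buffer.push(stats)` as the fourth argument to `startToDiagnose`, and call the function returned by `startChartLoop` once the run finishes or is stopped early.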

## Notes

- Use the stats callback for real-time charting, and keep the callback lightweight.
- Read final report fields through an adapter layer so that field changes between SDK versions stay in one place.
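
One way to sketch that adapter layer is a table of candidate paths per field, tried in order. The helper names are placeholders; `FIELD_PATHS` covers the report field variants `basicInfo` vs `basicInfoEntries` and `supportedFeatures` vs `featureEntries`.

```javascript
// Candidate paths for each report field, tried in order.
const FIELD_PATHS = {
  basicInfo: ["basicInfo", "basicInfoEntries"],
  supportedFeatures: ["supportedFeatures", "featureEntries"],
};

// Reads a dotted path, returning undefined if any segment is missing.
function readPath(obj, path) {
  return path.split(".").reduce((value, key) => value?.[key], obj);
}

// Hypothetical adapter: maps a raw report onto a stable shape for the app.
function adaptReport(raw) {
  const adapted = { raw, missing: [] };
  for (const [field, paths] of Object.entries(FIELD_PATHS)) {
    // Use the first candidate path that resolves to a defined value.
    const value = paths.map((path) => readPath(raw, path)).find((v) => v !== undefined);
    adapted[field] = value ?? null;
    if (value === undefined) adapted.missing.push(field);
  }
  return adapted;
}
```

UI code reads only the adapted fields, so a renamed field means one new entry in `FIELD_PATHS`. Logging a non-empty `missing` list helps surface drift after an SDK upgrade, and `raw` keeps the original report for debugging.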
