# Diagnostic Page Pattern

```javascript
import { Prober } from "@zoom/probesdk";

// Single Prober instance shared by runDeviceChecks() and cleanupStream().
const prober = new Prober();

export async function runDeviceChecks(videoCanvas) {
  const permission = await prober.requestMediaDevicePermission({ audio: true, video: true });
  if (permission.error) return { ok: false, stage: "permission", error: permission.error };

  const devices = await prober.requestMediaDevices();
  if (devices.error) return { ok: false, stage: "devices", error: devices.error };

  const cameraId = devices.devices?.find((d) => d.kind === "videoinput")?.deviceId || "default";
  const micId = devices.devices?.find((d) => d.kind === "audioinput")?.deviceId || "default";
  const speakerId = devices.devices?.find((d) => d.kind === "audiooutput")?.deviceId;

  const audioResult = await prober.diagnoseAudio(
    { audio: { deviceId: micId }, video: false },
    { audio: { deviceId: speakerId }, video: false },
    5000
  );

  const videoResult = await prober.diagnoseVideo(
    { video: { deviceId: cameraId } },
    { rendererType: 2, target: videoCanvas }
  );

  return { ok: true, devices: devices.devices, audioResult, videoResult };
}

/**
 * Releases a media stream, then runs the prober's own cleanup.
 *
 * @param {*} [stream] - Stream to release; the release step is skipped when it is missing.
 * @throws Any error raised by `releaseMediaStream`, after `cleanup()` has run.
 */
export function cleanupStream(stream) {
  try {
    if (stream) prober.releaseMediaStream(stream);
  } finally {
    // Run even if releasing the stream throws.
    prober.cleanup();
  }
}
```

## Notes

- The `target` passed to `diagnoseVideo` must be the kind of element that the chosen `rendererType` requires.
- Always release media streams when diagnostics are complete.
