# Zoom Probe SDK (Overview)

Probe SDK is a web diagnostics SDK that validates media devices, network quality, and browser capabilities before a meeting or session workflow starts.
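
As a minimal sketch of how an app might act on those three areas, the snippet below combines diagnostic results into a single go/no-go decision before joining. It does not call Probe SDK: `CheckResult`, `Readiness`, `evaluateReadiness`, the area names, and the sample results are all hypothetical, and it assumes your app maps the SDK's real output into this shape.

```typescript
// Assumption: every type and name here is hypothetical, not part of the Probe SDK API.
type CheckArea = "devices" | "network" | "browser";

interface CheckResult {
  area: CheckArea;
  passed: boolean;
  detail: string; // Short human-readable explanation of the result.
}

interface Readiness {
  ready: boolean;
  blockers: string[];
}

// Assumption: all three areas must pass before the user joins.
const REQUIRED_AREAS: readonly CheckArea[] = ["devices", "network", "browser"];

function evaluateReadiness(results: readonly CheckResult[]): Readiness {
  const blockers: string[] = [];
  for (const area of REQUIRED_AREAS) {
    const areaResults = results.filter((result) => result.area === area);
    // An area with no results blocks the join instead of passing silently.
    if (areaResults.length === 0) {
      blockers.push(`${area}: not checked`);
    }
    // Each failed check in the area becomes its own blocker.
    for (const result of areaResults) {
      if (!result.passed) {
        blockers.push(`${area}: ${result.detail}`);
      }
    }
  }
  return { ready: blockers.length === 0, blockers };
}

// Illustrative input only: the network check failed and the browser check never ran.
const verdict = evaluateReadiness([
  { area: "devices", passed: true, detail: "camera and microphone found" },
  { area: "network", passed: false, detail: "quality below app threshold" },
]);

console.log(verdict.ready); // false
console.log(verdict.blockers.join("; ")); // network: quality below app threshold; browser: not checked
```

Treating an unchecked area as a blocker is one possible policy; an app could instead downgrade some areas to warnings and let the user continue.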

For full documentation and navigation, start at [SKILL.md](SKILL.md).

## Quick Links

- [Architecture and Lifecycle](concepts/architecture-and-lifecycle.md)
- [High-Level Scenarios](scenarios/high-level-scenarios.md)
- [Diagnostic Page Pattern](examples/diagnostic-page-pattern.md)
- [Comprehensive Network Pattern](examples/comprehensive-network-pattern.md)
- [Probe Reference Map](references/probe-reference-map.md)
- [Sample Validation](references/samples-validation.md)
- [Common Issues](troubleshooting/common-issues.md)
