# Probe SDK Environment Variables

Probe SDK does not require Zoom Marketplace credentials for core diagnostics.

## Required `.env` keys

- None required by the SDK itself.

## Optional `.env` keys (app-level conventions)

| Key | Required | Description | Where to find the value |
|-----|----------|-------------|-------------------------|
| `PROBE_JS_URL` | Optional | Override URL for the probe runtime JS | Hosted by your app/infrastructure (leave empty to use the default) |
| `PROBE_WASM_URL` | Optional | Override URL for the probe runtime WASM loader | Hosted by your app/infrastructure (leave empty to use the default) |
| `PROBE_DOMAIN` | Optional | Domain target for diagnostic probes | Usually `zoom.us` or your approved diagnostic domain |
| `PROBE_DURATION_MS` | Optional | Probe duration in milliseconds | Chosen by your product policy (defaults align with SDK guidance) |
| `PROBE_CONNECT_TIMEOUT_MS` | Optional | Probe connect timeout in milliseconds | Chosen by your product policy |
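
Because these keys are app-level conventions, your app is the one that parses them. A minimal sketch, assuming empty values mean "use the default" and the `_MS` keys must be positive integers. `ProbeEnvConfig`, `loadProbeEnv`, the helpers, and the field names are hypothetical and are not part of the Probe SDK API.

```typescript
// Hypothetical app-level config shape; not a Probe SDK type.
interface ProbeEnvConfig {
  jsUrl?: string;
  wasmUrl?: string;
  domain?: string;
  durationMs?: number;
  connectTimeoutMs?: number;
}

type ProbeEnv = Record<string, string | undefined>;

// Treats missing, empty, and whitespace-only values as unset.
function readString(env: ProbeEnv, key: string): string | undefined {
  const value = env[key]?.trim();
  return value ? value : undefined;
}

// Assumption: millisecond values must be positive integers.
function readMs(env: ProbeEnv, key: string): number | undefined {
  const raw = readString(env, key);
  if (raw === undefined) return undefined;
  if (!/^[1-9]\d*$/.test(raw)) {
    throw new Error(`${key} must be a positive integer, got "${raw}"`);
  }
  return Number(raw);
}

// Hypothetical loader: unset keys stay undefined so defaults can apply later.
function loadProbeEnv(env: ProbeEnv): ProbeEnvConfig {
  return {
    jsUrl: readString(env, "PROBE_JS_URL"),
    wasmUrl: readString(env, "PROBE_WASM_URL"),
    domain: readString(env, "PROBE_DOMAIN"),
    durationMs: readMs(env, "PROBE_DURATION_MS"),
    connectTimeoutMs: readMs(env, "PROBE_CONNECT_TIMEOUT_MS"),
  };
}

// Illustrative values only, not recommended defaults.
const probeConfig = loadProbeEnv({
  PROBE_JS_URL: "",
  PROBE_DOMAIN: "zoom.us",
  PROBE_CONNECT_TIMEOUT_MS: "5000",
});
```

Taking the environment as a parameter (for example `process.env` in Node.js, or values injected by your bundler) keeps the loader easy to test, and throwing on a malformed number surfaces a typo at startup instead of mid-probe.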

## Notes

- Because no OAuth credentials are required, Probe SDK is a good fit for a lightweight preflight page that runs before auth-sensitive flows.
- Do not require `ZOOM_CLIENT_ID`, `ZOOM_CLIENT_SECRET`, or account-level OAuth tokens for core Probe diagnostics.
- Keep the assets behind `PROBE_JS_URL` and `PROBE_WASM_URL` on the same version as the installed SDK package to avoid a JS/WASM mismatch.
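
One way to catch version drift is a startup or CI check on the override URLs. A minimal sketch, assuming you host assets under a path segment that holds the version (such as `/1.2.3/`). That layout, the function names, the example URLs, and the version numbers are hypothetical.

```typescript
// Assumption: the version is a path segment such as /1.2.3/ or /v1.2.3/.
function versionFromUrl(url: string): string | undefined {
  const match = /\/v?(\d+\.\d+\.\d+)\//.exec(url);
  return match ? match[1] : undefined;
}

// Hypothetical check: returns one message per override that does not match.
function findVersionMismatches(
  packageVersion: string,
  jsUrl?: string,
  wasmUrl?: string,
): string[] {
  const overrides: Array<[string, string | undefined]> = [
    ["PROBE_JS_URL", jsUrl],
    ["PROBE_WASM_URL", wasmUrl],
  ];
  const problems: string[] = [];
  for (const [key, url] of overrides) {
    if (!url) continue; // Unset override: nothing to compare.
    const found = versionFromUrl(url);
    if (found !== packageVersion) {
      problems.push(`${key}: expected ${packageVersion}, found ${found ?? "no version"}`);
    }
  }
  return problems;
}

// Placeholder URLs and versions: only the WASM override is out of date.
const mismatches = findVersionMismatches(
  "1.2.3",
  "https://example.com/probe/1.2.3/probe.js",
  "https://example.com/probe/1.2.2/probe-wasm.js",
);
```

Comparing each URL to the package version, rather than only to each other, also catches the case where both overrides are stale after a package upgrade.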
