# Probe SDK Reference Map

## Canonical Documentation

- Product docs: https://developers.zoom.us/docs/probe-sdk/
- Get started: https://developers.zoom.us/docs/probe-sdk/get-started/
- API reference: https://marketplacefront.zoom.us/sdk/probe/index.html

## Core Classes

- `Prober`
- `Reporter`

## Core Methods

Collected from the global and class pages of the API reference:

- `requestMediaDevicePermission`
- `requestMediaDevices`
- `diagnoseAudio`
- `diagnoseVideo`
- `startToDiagnose`
- `stopToDiagnose`
- `stopToDiagnoseVideo`
- `releaseMediaStream`
- `reportBasicInfo`
- `reportFeatures`
- `cleanup`
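
A minimal sketch of how a few of these methods might be sequenced, with teardown in a `finally` block so `cleanup` runs even when a step fails. `listDevicesWithPermission` and `createStubProber` are hypothetical helpers; the stub stands in for the SDK so the sketch runs without a browser.

```javascript
// Hypothetical helper. `prober` is a Prober instance (or the stub below).
async function listDevicesWithPermission(prober) {
  try {
    const permission = await prober.requestMediaDevicePermission({
      audio: true,
      video: true,
    });
    if (permission.error) throw permission.error;

    const result = await prober.requestMediaDevices();
    if (result.error) throw result.error;
    return result.devices;
  } finally {
    // Runs on success and on failure.
    prober.cleanup();
  }
}

// Hypothetical stand-in for the SDK that records each call name in `calls`.
function createStubProber(calls, permissionError) {
  return {
    async requestMediaDevicePermission() {
      calls.push("requestMediaDevicePermission");
      return permissionError ? { error: permissionError } : {};
    },
    async requestMediaDevices() {
      calls.push("requestMediaDevices");
      return { devices: [{ kind: "audioinput" }, { kind: "videoinput" }] };
    },
    cleanup() {
      calls.push("cleanup");
    },
  };
}

const demoCalls = [];
listDevicesWithPermission(createStubProber(demoCalls)).then((devices) => {
  console.log(devices.length, demoCalls.join(" -> "));
});
```

Passing the prober in as a parameter keeps the sequencing logic testable with a stub and leaves SDK construction to the caller.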

## Key Enums/Constants

- `RENDERER_TYPE`
- `NETWORK_QUALITY_LEVEL`
- `BANDWIDTH_QUALITY_LEVEL`
- `PROTOCOL_TYPE`
- `ERR_CODE`
- `SUPPORTED_FEATURE_INDEX`
- `BASIC_INFO_ATTR_INDEX`

## Changelog and Package

- Changelog: https://developers.zoom.us/changelog/probe-sdk/
- npm package: https://www.npmjs.com/package/@zoom/probesdk
- Sample source: https://github.com/zoom/probesdk-web
