# Probe SDK Sample Validation and Drift Notes

Validated sample:
- `zoom/probesdk-web`

## Lifecycle and Architecture Patterns Confirmed

- `Prober` is initialized first, and diagnostics then run in stages.
- Targeted checks (`diagnoseAudio`, `diagnoseVideo`) are explicitly separated from the comprehensive network probe (`startToDiagnose`).
- Cleanup and stream lifecycle methods are critical for stable page behavior.
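
The lifecycle above can be sketched as a staged run with guaranteed cleanup. This is a minimal sketch, not the sample's code: `ProberLike`, `DiagnosticInputs`, `createProber`, and `runStagedDiagnostics` are this example's own helper names.

```typescript
// Stand-in type for the `Prober` methods used below.
interface ProberLike {
  diagnoseAudio(
    inputConstraints: unknown,
    outputConstraints: unknown,
    duration: unknown
  ): Promise<unknown>;
  diagnoseVideo(
    constraints: unknown,
    options: { rendererType: unknown; target: unknown }
  ): Promise<unknown>;
  startToDiagnose(
    jsUrl: unknown,
    wasmUrl: unknown,
    config: unknown,
    statsListener: unknown
  ): Promise<unknown>;
  cleanup(): void;
}

interface DiagnosticInputs {
  inputConstraints: unknown;
  outputConstraints: unknown;
  duration: unknown;
  videoConstraints: unknown;
  rendererType: unknown;
  target: unknown;
  jsUrl: unknown;
  wasmUrl: unknown;
  config: unknown;
  statsListener: unknown;
}

interface StagedResult {
  audio: unknown;
  video: unknown;
  report: unknown;
}

// Hypothetical helper: initialize, run the stages in order, always clean up.
async function runStagedDiagnostics(
  createProber: () => ProberLike,
  inputs: DiagnosticInputs
): Promise<StagedResult> {
  const prober = createProber();
  try {
    // Targeted checks first.
    const audio = await prober.diagnoseAudio(
      inputs.inputConstraints,
      inputs.outputConstraints,
      inputs.duration
    );
    const video = await prober.diagnoseVideo(inputs.videoConstraints, {
      rendererType: inputs.rendererType,
      target: inputs.target,
    });
    // Comprehensive network probe last.
    const report = await prober.startToDiagnose(
      inputs.jsUrl,
      inputs.wasmUrl,
      inputs.config,
      inputs.statsListener
    );
    return { audio, video, report };
  } finally {
    // Runs whether the stages resolve or one of them rejects.
    prober.cleanup();
  }
}
```

Placing teardown in `finally` means a failed stage cannot skip cleanup, and passing a factory makes the flow easy to test with a fake prober.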

## Contradictions and Drift Indicators

- Doc snippet drift:
  - Some docs use the video options key `type`, while the reference and the sample prefer `rendererType`.
- Report shape drift:
  - Docs show `basicInfo`/`supportedFeatures`, whereas the sample README also references `basicInfoEntries`/`featureEntries`.
- Timeout example variance:
  - The docs and the sample show different `connectTimeout` defaults in their code snippets.
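
One way to surface these indicators during QA is a small key check over the objects an app actually passes and receives. This is a rough sketch: `findDrift` and its parameters are hypothetical, and it assumes the drifting keys sit at the top level of each object.

```typescript
type Fields = Record<string, unknown>;

// Hypothetical helper. Assumption: all keys checked here are top-level.
function findDrift(
  videoOptions: Fields,
  report: Fields,
  probeConfig: Fields
): string[] {
  const notes: string[] = [];

  // Doc snippet drift: `type` is present without the preferred `rendererType`.
  if ("type" in videoOptions && !("rendererType" in videoOptions)) {
    notes.push("video options use `type` instead of `rendererType`");
  }

  // Report shape drift: the names from the sample README are present.
  if ("basicInfoEntries" in report || "featureEntries" in report) {
    notes.push("report uses `basicInfoEntries`/`featureEntries`");
  }

  // Timeout variance: no explicit value, so an unverified default would apply.
  if (!("connectTimeout" in probeConfig)) {
    notes.push("`connectTimeout` is not set explicitly");
  }

  return notes;
}
```

An empty result only means none of these three indicators matched; it does not validate the values themselves.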

## Recommendations

- Read diagnostic report fields through an adapter layer.
- Normalize renderer options through a shared utility in your app.
- Keep a browser matrix in your own QA docs and update it quarterly.
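
The first two recommendations might look like the following minimal sketch. `adaptReport`, `normalizeVideoOptions`, and the types are hypothetical. It assumes each pair of names (`basicInfo`/`basicInfoEntries`, `supportedFeatures`/`featureEntries`, `type`/`rendererType`) carries equivalent data, which is worth verifying against the SDK version you ship.

```typescript
// Assumption: each pair of fields holds equivalent data under two names.
interface RawReport {
  basicInfo?: unknown;
  basicInfoEntries?: unknown;
  supportedFeatures?: unknown;
  featureEntries?: unknown;
}

// Hypothetical app-facing shape with one stable name per field.
interface AppReport {
  basicInfo: unknown;
  supportedFeatures: unknown;
}

// Hypothetical adapter: prefer the documented name, fall back to the README name.
function adaptReport(raw: RawReport): AppReport {
  return {
    basicInfo: raw.basicInfo ?? raw.basicInfoEntries,
    supportedFeatures: raw.supportedFeatures ?? raw.featureEntries,
  };
}

// Hypothetical utility: emit only `rendererType`, accepting `type` as a fallback.
function normalizeVideoOptions(
  options: Record<string, unknown>
): Record<string, unknown> {
  const { type, rendererType, ...rest } = options;
  const resolved = rendererType ?? type;
  // Omit the key entirely when neither spelling has a value.
  return resolved == null ? rest : { ...rest, rendererType: resolved };
}
```

With both helpers at the SDK boundary, a future field rename only needs a change in one place.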
