# Probe SDK Source Map

## Crawled Docs (local raw-docs)

- `tools/zoom-crawler/raw-docs/developers.zoom.us/docs/probe-sdk/get-started.md`
- `tools/zoom-crawler/raw-docs/marketplacefront.zoom.us/sdk/probe/index.md`
- `tools/zoom-crawler/raw-docs/marketplacefront.zoom.us/sdk/probe/Prober.md`
- `tools/zoom-crawler/raw-docs/marketplacefront.zoom.us/sdk/probe/Reporter.md`
- `tools/zoom-crawler/raw-docs/marketplacefront.zoom.us/sdk/probe/global.md`

## External Validation Source

- `zoom/probesdk-web` (GitHub repository)
