# Probe SDK Versioning and Compatibility

## Upgrade Strategy

Use the standard upgrade workflow:
- [../../general/references/sdk-upgrade-workflow.md](../../general/references/sdk-upgrade-workflow.md)

## Compatibility Risks

- The renderer option name differs across docs and examples (`type` vs `rendererType`).
- Report object field names drift (`basicInfo` vs `basicInfoEntries`, `supportedFeatures` vs `featureEntries`).
- The browser support table may lag behind current browser versions.
- Runtime JS/WASM URL overrides can point at mismatched assets (for example, files from different releases).
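
One way to contain the naming drift is a thin adapter between the SDK and your app. This is a minimal sketch, assuming each pair of names carries the same meaning and value shape; confirm that against your pinned release. `pickField`, `normalizeReport`, `buildRendererOptions`, and `NormalizedReport` are hypothetical helpers, not SDK APIs.

```typescript
// Hypothetical app-side shape; not an SDK type.
interface NormalizedReport {
  basicInfo: unknown;
  supportedFeatures: unknown;
}

// Hypothetical helper: returns the first defined field, or throws if none is set.
function pickField(source: Record<string, unknown>, names: string[]): unknown {
  for (const fieldName of names) {
    if (source[fieldName] !== undefined) {
      return source[fieldName];
    }
  }
  throw new Error(`Missing report field: expected one of ${names.join(", ")}`);
}

// Hypothetical helper. Assumption: both spellings hold equivalent data.
function normalizeReport(raw: Record<string, unknown>): NormalizedReport {
  return {
    basicInfo: pickField(raw, ["basicInfo", "basicInfoEntries"]),
    supportedFeatures: pickField(raw, ["supportedFeatures", "featureEntries"]),
  };
}

// Hypothetical helper: emits only the key your pinned release accepts.
function buildRendererOptions(
  key: "type" | "rendererType",
  renderer: unknown,
): Record<string, unknown> {
  return { [key]: renderer };
}
```

Throwing on a missing field turns a future rename into a visible failure instead of a silently empty report. If an early stop yields a partial report in your pinned release, relax the check for that path.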

## Safe Upgrade Checklist

- Pin and record the current and target `@zoom/probesdk` versions.
- Compare the get-started docs, API reference, and sample repo behavior, and note any differences.
- Validate all renderer targets in your browser matrix.
- Validate both the full diagnostic completion path and the early stop path.
- Validate the report schema adapter and its downstream consumers.
- Pin JS/WASM assets to the same Probe SDK release and prevent mixed-version loading.
- Add a cache-busting strategy for JS/WASM updates (asset fingerprinting or versioned URLs).
- Confirm CDN/browser cache invalidation behavior before production rollout.
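
The asset pinning and cache-busting steps can be sketched with versioned URLs: derive both asset URLs from one version string, then reject any override that does not match it. This assumes self-hosted assets under a `<base>/<version>/` path. The base URL, version number, and helper names are placeholders, not SDK values.

```typescript
// Hypothetical app-side shape; map it onto the SDK's actual URL override options.
interface ProbeAssetUrls {
  jsUrl: string;
  wasmUrl: string;
}

// Hypothetical helper. Assumption: assets live under <baseUrl>/<version>/.
function buildAssetUrls(baseUrl: string, version: string): ProbeAssetUrls {
  const root = `${baseUrl.replace(/\/+$/, "")}/${encodeURIComponent(version)}`;
  return { jsUrl: `${root}/prober.js`, wasmUrl: `${root}/prober.wasm` };
}

// Hypothetical helper: throws unless both URLs have the version as a path segment.
function assertPinnedRelease(urls: ProbeAssetUrls, version: string): void {
  const expected = encodeURIComponent(version);
  for (const url of [urls.jsUrl, urls.wasmUrl]) {
    // Drop the query string and fragment so only path segments are compared.
    const segments = url.split(/[?#]/)[0].split("/");
    if (!segments.some((segment) => segment === expected)) {
      throw new Error(`Asset is not pinned to release ${version}: ${url}`);
    }
  }
}

// Placeholder version and base URL.
const pinnedVersion = "1.2.3";
const assetUrls = buildAssetUrls("https://cdn.example.com/probesdk", pinnedVersion);
assertPinnedRelease(assetUrls, pinnedVersion);
```

Each release gets new URLs, so caches cannot serve an older file for the new version. The check only inspects URLs, so it does not catch the wrong file uploaded under the right path.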
