# Probe SDK High-Level Scenarios

## 1) Meeting Pre-Join Readiness Gate

- Run Probe diagnostics before showing the Meeting SDK join button.
- Block joining on severe failures (no media permissions, fatal network score).
- Show guidance and a retry path for recoverable failures.
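
A minimal sketch of the gate decision, assuming the Probe results have already been mapped into an app-defined summary. `ReadinessSummary`, `decideJoinGate`, the 0-100 score scale, and both thresholds are hypothetical, not Probe SDK APIs.

```typescript
// Hypothetical app-level summary; not a Probe SDK type.
interface ReadinessSummary {
  micPermission: boolean;
  cameraPermission: boolean;
  networkScore: number; // assumed 0-100 scale, higher is better
}

type GateDecision =
  | { action: "allow" }
  | { action: "retry"; guidance: string }
  | { action: "block"; reason: string };

// Assumed thresholds; tune them against your own data.
const FATAL_NETWORK_SCORE = 20;
const DEGRADED_NETWORK_SCORE = 50;

function decideJoinGate(s: ReadinessSummary): GateDecision {
  // Severe failures are checked first so they always win over retry hints.
  if (!s.micPermission && !s.cameraPermission) {
    return { action: "block", reason: "No media permissions granted" };
  }
  if (s.networkScore < FATAL_NETWORK_SCORE) {
    return { action: "block", reason: "Network score is in the fatal range" };
  }
  // Recoverable failures: tell the user what to fix, then rerun diagnostics.
  if (!s.micPermission || !s.cameraPermission) {
    return { action: "retry", guidance: "Grant the missing device permission" };
  }
  if (s.networkScore < DEGRADED_NETWORK_SCORE) {
    return { action: "retry", guidance: "Try a more stable network" };
  }
  return { action: "allow" };
}
```

The UI would render the join button only for `allow`, and a retry control only for `retry`.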

## 2) Video Session Quality Predictor

- Use Probe results to drive the Video SDK session UX.
- Choose the default video quality and renderer path based on capability checks.
- Fall back to an audio-first profile when network quality is poor.
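
One way to express this selection is sketched here, assuming capability checks yield a list of supported renderers plus a network score. The renderer labels, preference order, resolutions, thresholds, and `pickSessionProfile` are hypothetical, not Probe SDK or Video SDK identifiers.

```typescript
// Hypothetical renderer labels; map them to the options your integration exposes.
type RendererPath = "webgpu" | "webgl2" | "webgl" | "video-tag";

interface SessionProfile {
  mode: "video" | "audio-first";
  maxVideoHeight: number; // 0 means start with video off
  renderer: RendererPath;
}

// Assumed preference order, most preferred first.
const RENDERER_PREFERENCE: RendererPath[] = ["webgpu", "webgl2", "webgl"];

function pickRenderer(supported: RendererPath[]): RendererPath {
  for (const candidate of RENDERER_PREFERENCE) {
    if (supported.indexOf(candidate) !== -1) return candidate;
  }
  return "video-tag"; // fallback when no preferred renderer is supported
}

// networkScore uses an assumed 0-100 scale; thresholds are assumptions too.
function pickSessionProfile(
  supported: RendererPath[],
  networkScore: number
): SessionProfile {
  const renderer = pickRenderer(supported);
  if (networkScore < 40) {
    return { mode: "audio-first", maxVideoHeight: 0, renderer };
  }
  const maxVideoHeight = networkScore >= 75 ? 720 : 360;
  return { mode: "video", maxVideoHeight, renderer };
}
```

A renderer is chosen even for the audio-first profile, so video can be enabled later if the network recovers.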

## 3) Support/Triage Diagnostic Capture

- Collect the final diagnostic report for helpdesk workflows.
- Attach the report to the support ticket to reduce reproduction time.
- Compare the report against a known-good baseline for the same browser/OS cohort.
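
The baseline comparison can be sketched as a relative-tolerance check, assuming a few lower-is-better metrics are extracted from the report. The metric names, cohort key format, 25% tolerance, and sample numbers are hypothetical placeholders, not the Probe report schema.

```typescript
// Hypothetical metrics extracted from a report; lower is better for all three.
interface NetworkMetrics {
  rttMs: number;
  jitterMs: number;
  packetLossPct: number;
}

const METRIC_KEYS: Array<keyof NetworkMetrics> = ["rttMs", "jitterMs", "packetLossPct"];

// Returns the metrics that exceed the cohort baseline by more than `tolerance`,
// or null when no baseline exists for that browser/OS cohort.
function findRegressions(
  observed: NetworkMetrics,
  browser: string,
  os: string,
  baselines: Record<string, NetworkMetrics>,
  tolerance = 0.25 // assumed: 25% worse than baseline counts as a regression
): Array<keyof NetworkMetrics> | null {
  const baseline = baselines[`${browser}/${os}`];
  if (!baseline) return null;
  return METRIC_KEYS.filter((k) => observed[k] > baseline[k] * (1 + tolerance));
}

// Placeholder values for illustration only.
const sampleBaselines: Record<string, NetworkMetrics> = {
  "chrome/windows": { rttMs: 60, jitterMs: 10, packetLossPct: 0.5 },
};
const regressions = findRegressions(
  { rttMs: 150, jitterMs: 11, packetLossPct: 0.4 },
  "chrome",
  "windows",
  sampleBaselines
); // ["rttMs"]
```

Returning `null` for an unknown cohort lets the ticket say "no baseline" rather than implying a clean result.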

## 4) Managed Device Certification

- Run automated checks across approved browser/device matrix.
- Persist pass/fail score and feature support profile.
- Use certification output to guide endpoint policy and rollout.
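
A minimal sketch of building one certification record per matrix entry, assuming each check reduces to a boolean. The feature names, the required list, the scoring rule, and `certify` are hypothetical.

```typescript
// Hypothetical record to persist for each browser/device combination.
interface CertificationRecord {
  browser: string;
  device: string;
  passed: boolean;
  score: number; // fraction of checks that passed, from 0 to 1
  features: Record<string, boolean>;
}

// Assumed policy: these features are mandatory, all others only affect the score.
const REQUIRED_FEATURES = ["audioCapture", "videoCapture"];

function certify(
  browser: string,
  device: string,
  features: Record<string, boolean>
): CertificationRecord {
  const keys = Object.keys(features);
  const supported = keys.filter((k) => features[k]).length;
  return {
    browser,
    device,
    // A required feature that was never checked counts as a failure.
    passed: REQUIRED_FEATURES.every((f) => features[f] === true),
    score: keys.length === 0 ? 0 : supported / keys.length,
    features,
  };
}

// Placeholder input for illustration only.
const certRecord = certify("edge", "laptop-model-a", {
  audioCapture: true,
  videoCapture: true,
  screenShare: true,
  virtualBackground: false,
}); // passed: true, score: 0.75
```

Keeping `passed` separate from `score` lets policy gate on mandatory features while rollout ordering uses the score.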

## 5) Incident Response Validation

- During outage or performance alerts, run Probe tests from the affected geographies.
- Distinguish local device failures from issues on the network path to Zoom service zones.
- Route the incident response based on network-level and protocol-specific findings.
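
This triage can be sketched as a simple heuristic over the runs from one geography: widespread protocol failures on healthy devices suggest a path issue rather than a device issue. The run shape, protocol labels, route names, and 50% threshold are hypothetical.

```typescript
// Hypothetical protocol labels and per-run summary; not Probe SDK types.
type ProbeProtocol = "https" | "websocket" | "datachannel";

interface ProbeRun {
  deviceChecksPassed: boolean;
  failedProtocols: ProbeProtocol[];
}

interface IncidentTriage {
  route: "service-path" | "endpoint" | "local-network" | "inconclusive";
  protocols: ProbeProtocol[]; // distinct protocols that failed on healthy devices
}

const WIDESPREAD_FAILURE_RATE = 0.5; // assumed threshold

function triageGeo(runs: ProbeRun[]): IncidentTriage {
  // Only healthy devices give trustworthy evidence about the network path.
  const healthy = runs.filter((r) => r.deviceChecksPassed);
  const pathFailures = healthy.filter((r) => r.failedProtocols.length > 0);

  const protocols: ProbeProtocol[] = [];
  for (const run of pathFailures) {
    for (const p of run.failedProtocols) {
      if (protocols.indexOf(p) === -1) protocols.push(p);
    }
  }

  const rate = healthy.length === 0 ? 0 : pathFailures.length / healthy.length;
  if (rate >= WIDESPREAD_FAILURE_RATE) return { route: "service-path", protocols };
  if (healthy.length < runs.length) return { route: "endpoint", protocols };
  if (pathFailures.length > 0) return { route: "local-network", protocols };
  return { route: "inconclusive", protocols };
}
```

If all runs share one office network or proxy, a `service-path` result may still have a local cause, so sample from more than one network where possible.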
