# Probe SDK Common Issues

## Permissions denied or missing streams

Symptoms:
- The permission request returns an error.
- No stream is returned for diagnostics.

Checks:
- The page runs in a secure context (HTTPS).
- The page is not served over plain `http://`, does not load mixed content, and is not inside an iframe whose permissions policy blocks the camera or microphone.
- Browser-level camera/mic permissions are granted.
- The camera or microphone is not locked by another app.
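
These checks can be narrowed down from the failure itself. This is a minimal sketch that takes the error name from a failed `getUserMedia` call. `explainMediaFailure` and its return labels are hypothetical, not part of the Probe SDK.

```typescript
// Hypothetical labels, each pointing at a likely cause to check first.
type MediaFailureCause =
  | "insecure-context"
  | "denied-or-policy-blocked"
  | "device-busy"
  | "no-device"
  | "unknown";

// Hypothetical helper. errorName is the DOMException name
// produced by getUserMedia.
function explainMediaFailure(
  isSecure: boolean,
  errorName?: string,
): MediaFailureCause {
  // Capture is unavailable outside a secure context, so check this first.
  if (!isSecure) return "insecure-context";

  switch (errorName) {
    case "NotAllowedError": // denied by the user, browser, or permissions policy
      return "denied-or-policy-blocked";
    case "NotReadableError": // access granted, but the device could not be opened
      return "device-busy";
    case "NotFoundError": // no device matches the request
      return "no-device";
    default:
      return "unknown";
  }
}
```

In the browser, call it as `explainMediaFailure(window.isSecureContext, error.name)`, where `error` is the error caught from `getUserMedia`. `NotReadableError` also covers other OS or hardware faults, so treat `device-busy` as a hint only.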

## No media devices detected

Symptoms:
- `requestMediaDevices` returns empty sets for mic/camera/speaker.

Checks:
- OS-level privacy settings allow browser device access.
- External USB/Bluetooth devices are connected before page load.
- If virtual devices are used, their drivers are installed and the browser recognizes them.
- Browser enterprise policies are not blocking media device enumeration.
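
One way to separate an SDK problem from an OS or browser problem is to compare the `requestMediaDevices` result with what the browser enumerates directly. This is a sketch using the standard `kind` values returned by `navigator.mediaDevices.enumerateDevices()`; `findMissingDeviceKinds` is a hypothetical helper, not an SDK call.

```typescript
// Standard MediaDeviceInfo.kind values for mic, camera, and speaker.
const EXPECTED_KINDS = ["audioinput", "videoinput", "audiooutput"];

// Hypothetical helper: returns the kinds for which no device was listed.
function findMissingDeviceKinds(devices: { kind: string }[]): string[] {
  return EXPECTED_KINDS.filter(
    (kind) => !devices.some((device) => device.kind === kind),
  );
}
```

Call it as `findMissingDeviceKinds(await navigator.mediaDevices.enumerateDevices())` after permission is granted, because browsers limit the list until then. If the browser is missing the same kinds, the cause is likely outside the SDK.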

## Video diagnostic fails to render

Symptoms:
- `diagnoseVideo` fails with an error, or the render target stays blank.

Checks:
- The renderer option key and the render target both match the selected renderer.
- The `video-tag` renderer targets an `HTMLVideoElement`.
- WebGL/WebGL2/WebGPU renderers target an `HTMLCanvasElement` or `OffscreenCanvas`.
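
The renderer and target pairing can be validated before calling `diagnoseVideo`. This is a minimal sketch: `isTargetCompatible` is a hypothetical helper, and the `webgl`, `webgl2`, and `webgpu` strings are app-side labels assumed for illustration, not confirmed SDK option values.

```typescript
// Assumption: app-side labels; map them to the SDK's own renderer values.
type RendererLabel = "video-tag" | "webgl" | "webgl2" | "webgpu";

// Extracts the interface name from a tag such as "[object HTMLVideoElement]".
function interfaceName(target: unknown): string {
  return Object.prototype.toString.call(target).slice(8, -1);
}

// Hypothetical helper: true when the target type suits the renderer.
function isTargetCompatible(renderer: RendererLabel, target: unknown): boolean {
  const kind = interfaceName(target);
  if (renderer === "video-tag") return kind === "HTMLVideoElement";
  return kind === "HTMLCanvasElement" || kind === "OffscreenCanvas";
}
```

Comparing the interface name instead of using `instanceof` keeps the check working for elements created in another same-origin frame. It also rejects the `null` returned by a failed element lookup.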

## Network diagnostic never completes

Symptoms:
- `startToDiagnose` does not return the final report within the expected duration.

Checks:
- `probeDuration` and `connectTimeout` values are reasonable.
- Domain and optional JS/WASM URLs are reachable.
- Browser/network policies do not block probing paths.
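
An app-side deadline turns a silent hang into a visible error while the cause is investigated. This is a sketch, assuming `startToDiagnose` returns a promise that settles with the final report; `withDeadline` is a hypothetical helper, not part of the SDK.

```typescript
// Hypothetical helper: settles with `work`, or rejects once deadlineMs passes.
// Assumption: `work` is the promise for the final report.
function withDeadline<T>(
  work: Promise<T>,
  deadlineMs: number,
  onTimeout: () => void,
): Promise<T> {
  return new Promise<T>((resolve, reject) => {
    const timer = setTimeout(() => {
      reject(new Error(`Diagnostic exceeded ${deadlineMs} ms`));
      // Rejecting does not cancel `work`, so let the caller stop the probe.
      onTimeout();
    }, deadlineMs);

    work.then(
      (value) => {
        clearTimeout(timer);
        resolve(value);
      },
      (error) => {
        clearTimeout(timer);
        reject(error);
      },
    );
  });
}
```

Set `deadlineMs` above `probeDuration` plus `connectTimeout` (converted to milliseconds if needed) so a healthy run is not cut short, and call `stopToDiagnose` from `onTimeout`.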

## Report field mismatch in app code

Symptoms:
- Fields are `undefined` when the app parses the final report.

Checks:
- Add a compatibility adapter that accepts either `basicInfo` or `basicInfoEntries`.
- Add a compatibility adapter that accepts either `supportedFeatures` or `featureEntries`.
- Pin the SDK version and align parser tests with that version.
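
A single adapter can cover both field pairs so the rest of the app reads one set of names. This is a minimal sketch, assuming all four fields sit on the same object and each pair carries equivalent data; verify both against the pinned SDK version. `normalizeReport` and the two interfaces are hypothetical.

```typescript
// Assumption: both naming variants appear at the same level of the report.
interface RawProbeFields {
  basicInfo?: unknown;
  basicInfoEntries?: unknown;
  supportedFeatures?: unknown;
  featureEntries?: unknown;
}

// Hypothetical app-facing shape with one name per field.
interface NormalizedProbeFields {
  basicInfo: unknown;
  supportedFeatures: unknown;
}

function normalizeReport(raw: RawProbeFields): NormalizedProbeFields {
  // Use the first name when present, otherwise fall back to the alternate.
  const basicInfo = raw.basicInfo ?? raw.basicInfoEntries;
  const supportedFeatures = raw.supportedFeatures ?? raw.featureEntries;

  // Fail here rather than letting undefined spread through the parser.
  if (basicInfo == null || supportedFeatures == null) {
    throw new Error("Unrecognized report shape; check the SDK version");
  }
  return { basicInfo, supportedFeatures };
}
```

Throwing on an unknown shape makes a later field rename fail in the parser tests instead of showing up as empty values in the UI.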

## Residual resource usage after diagnostics

Symptoms:
- The camera indicator remains active after diagnostics finish.
- Memory/network usage persists after leaving the page.

Checks:
- Call `stopToDiagnoseVideo`, `releaseMediaStream`, or both once video diagnostics finish.
- Call `stopToDiagnose` on early exit.
- Call `cleanup()` on route/page teardown.
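
These calls are easier to guarantee when every exit path shares one teardown routine. This is a sketch in which each SDK call is wrapped in a callback, so no SDK signatures are assumed; `createTeardown` is a hypothetical helper.

```typescript
// Each step wraps one release call and may be synchronous or return a promise.
type TeardownStep = () => unknown;

// Hypothetical helper: runs the steps in order, at most once, and
// resolves with any errors they raised.
function createTeardown(steps: TeardownStep[]): () => Promise<unknown[]> {
  let pending: Promise<unknown[]> | undefined;

  const run = async (): Promise<unknown[]> => {
    const errors: unknown[] = [];
    for (const step of steps) {
      try {
        await step();
      } catch (error) {
        // Keep going so one failure does not skip the remaining releases.
        errors.push(error);
      }
    }
    return errors;
  };

  return () => {
    // Repeated calls reuse the first run instead of releasing twice.
    if (!pending) pending = run();
    return pending;
  };
}
```

Pass callbacks for `stopToDiagnose`, `stopToDiagnoseVideo`, `releaseMediaStream`, and `cleanup()`, then invoke the returned function from early-exit handlers and route teardown. Slow asynchronous steps may not finish during a full page unload.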
