# REST API 5-Minute Preflight Runbook

Use this before deep debugging. It catches common Zoom REST API integration failures fast.

## Skill Doc Standard Note

- The standard agent-skill entrypoint is `SKILL.md`.
- This runbook is a recommended operational convention, not a required skill file.
- In larger skill docs, `SKILL.md` also serves as the navigation hub.

## 1) Confirm Auth Flow and Endpoint

- Choose matching OAuth flow for use case (S2S/User/PKCE/Device).
- Use token URL `https://zoom.us/oauth/token`.

Wrong flow or token endpoint causes immediate auth failures.
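
A quick way to spot a flow mismatch is to compare the `grant_type` your app sends with the one its flow needs. This is a minimal sketch: the `grant_type_for` helper and its flow labels are hypothetical, and the User, PKCE, and Device values are assumed to follow the standard OAuth 2.0 grant names, so confirm them against the Zoom OAuth docs.

```bash
# Hypothetical helper: print the grant_type expected for a given flow.
# Assumption: non-S2S flows use the standard OAuth 2.0 grant names.
grant_type_for() {
  case "$1" in
    s2s)       echo "account_credentials" ;;
    user|pkce) echo "authorization_code" ;;  # PKCE also sends code_verifier
    device)    echo "urn:ietf:params:oauth:grant-type:device_code" ;;
    *)         echo "unknown flow: $1" >&2; return 1 ;;
  esac
}

grant_type_for s2s   # prints: account_credentials
```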

## 2) Confirm Scope and Account Context

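- Verify the token was granted every scope the endpoint requires.
- For admin or account-level operations, verify both app and account permissions.
- Re-authorize (or request a new token) after scope changes; existing tokens do not pick up new scopes.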
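
The scope check can be scripted by diffing granted scopes against required ones. A minimal sketch, assuming the token response returns a space-separated `scope` string as in standard OAuth 2.0; `missing_scopes` is hypothetical and the scope names are placeholders.

```bash
# Hypothetical helper: print each required scope absent from the granted list.
# Usage: missing_scopes "<space-separated granted scopes>" <required>...
# Returns 1 if anything is missing.
missing_scopes() {
  local granted=" $1 " scope rc=0
  shift
  for scope in "$@"; do
    # Surrounding spaces force a whole-scope match, not a substring match.
    if [[ "$granted" != *" $scope "* ]]; then
      echo "$scope"
      rc=1
    fi
  done
  return "$rc"
}

# Placeholder scope names; use the ones listed for your endpoint.
missing_scopes "user:read meeting:read" user:read meeting:write \
  || echo "Add the scopes listed above, then re-authorize."
```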

## 3) Confirm ID Semantics

- Distinguish the Meeting ID (numeric) from the Meeting UUID (identifies one meeting instance).
- URL-encode IDs placed in the path, and double-encode the UUID where the endpoint requires it.

### ID Sanity Rules

- Use numeric Meeting ID for many standard meeting operations.
- Use Meeting UUID for some past-instance/recording/report operations.
- If endpoint docs mention UUID and your value contains `/` or `+`, encode carefully.

If a resource "exists" in UI but API returns not found, ID type/encoding mismatch is a top cause.
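
The encoding step can be sketched in plain bash. This assumes ASCII UUIDs and that double-encoding applies when the UUID starts with `/` or contains `//` (check the endpoint docs); both function names and the sample UUIDs are hypothetical.

```bash
# Hypothetical helper: percent-encode everything except unreserved characters.
# Assumption: input is ASCII.
urlencode() {
  local LC_ALL=C s="$1" out="" c i
  for ((i = 0; i < ${#s}; i++)); do
    c="${s:i:1}"
    case "$c" in
      [A-Za-z0-9._~-]) out+="$c" ;;
      *) printf -v c '%%%02X' "'$c"; out+="$c" ;;
    esac
  done
  printf '%s\n' "$out"
}

# Hypothetical helper: encode once, or twice for a leading "/" or any "//".
encode_uuid() {
  local once
  once=$(urlencode "$1")
  if [[ "$1" == /* || "$1" == *//* ]]; then
    urlencode "$once"   # second pass turns each "%" into "%25"
  else
    printf '%s\n' "$once"
  fi
}

encode_uuid 'abc+def=='    # prints: abc%2Bdef%3D%3D
encode_uuid '/abc+def=='   # prints: %252Fabc%252Bdef%253D%253D
```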

## 4) Confirm Pagination and Rate Limits

- On paginated endpoints, keep passing `next_page_token` until it comes back empty.
- Retry with backoff on 429 and transient 5xx responses.
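
A minimal pagination sketch, assuming the last page returns an empty or missing `next_page_token`. The function names and the stub payloads are hypothetical, and `sed` stands in for a real JSON parser to keep the example dependency-free.

```bash
# Hypothetical fetcher: one page of meetings; $1 is the page token (may be empty).
list_meetings_page() {
  curl -fsS -G "https://api.zoom.us/v2/users/me/meetings" \
    -H "Authorization: Bearer $ZOOM_ACCESS_TOKEN" \
    --data-urlencode "page_size=30" \
    ${1:+--data-urlencode "next_page_token=$1"}
}

# Hypothetical helper: call a fetcher until no page token comes back.
paginate() {
  local fetch="$1" token="" body
  while :; do
    body=$("$fetch" "$token") || return 1
    printf '%s\n' "$body"
    # Assumption: the key and its value sit on the same line of JSON.
    token=$(printf '%s\n' "$body" \
      | sed -n 's/.*"next_page_token" *: *"\([^"]*\)".*/\1/p')
    [ -n "$token" ] || break
  done
}

# Offline stub with two made-up pages.
fake_page() {
  case "$1" in
    "") echo '{"next_page_token":"t2","meetings":[1]}' ;;
    t2) echo '{"next_page_token":"","meetings":[2]}' ;;
  esac
}

paginate fake_page
```

Run `paginate list_meetings_page` to walk real pages with a valid `ZOOM_ACCESS_TOKEN`.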

### Minimal Retry Policy

- On 429 or 5xx, use exponential backoff with jitter.
- Honor retry headers (such as `Retry-After`) when the response includes them.
- Route calls to high-volume endpoints through queue or batch workers.
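
The policy above can be sketched as exponential backoff with full jitter. The function names, the 5-attempt limit, and the 60-second cap are assumptions, and the `Retry-After` value is read as a date (parsed here with GNU `date -d`).

```bash
# Hypothetical helper: seconds to wait before the next attempt.
backoff_delay() {
  local attempt="$1" retry_after="${2:-}" cap retry_at delay
  # A Retry-After date takes priority over computed backoff.
  if [[ -n "$retry_after" ]] && retry_at=$(date -d "$retry_after" +%s 2>/dev/null); then
    delay=$(( retry_at - $(date +%s) ))
    if (( delay < 0 )); then delay=0; fi
    echo "$delay"
    return 0
  fi
  cap=$(( 2 ** attempt ))
  if (( cap > 60 )); then cap=60; fi   # assumed ceiling
  echo $(( RANDOM % (cap + 1) ))       # full jitter: 0..cap
}

# Hypothetical helper: run a command that prints "<status> [retry-after]".
# Prints the final status and returns 0 only for 2xx.
with_retry() {
  local max=5 attempt result status retry_after   # max is an assumed limit
  for ((attempt = 1; attempt <= max; attempt++)); do
    result=$("$@") || true
    read -r status retry_after <<< "$result"
    case "$status" in
      2??)     echo "$status"; return 0 ;;
      429|5??) if (( attempt < max )); then
                 sleep "$(backoff_delay "$attempt" "$retry_after")"
               fi ;;
      *)       break ;;   # not retryable
    esac
  done
  echo "$status"
  return 1
}

# Offline demo: a permanent 429 with a Retry-After date in the past exhausts all attempts.
with_retry echo "429 2000-01-01T00:00:00Z" || echo "gave up"
```

With curl 7.84 or newer, `-o body.json -w '%{http_code} %header{retry-after}'` produces the expected input format. Be careful retrying non-idempotent calls on 5xx, since the first attempt may already have succeeded.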

## 5) Confirm Webhook-Driven Workflows

- If the pipeline is event-driven, validate webhook signatures and handle retried (duplicate) deliveries.
- Acknowledge each webhook quickly, then process the event asynchronously.
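
To debug a signature mismatch, recompute the signature from a captured request. This sketch assumes the `x-zm-signature` header is `v0=` plus the hex HMAC-SHA256 of `v0:<x-zm-request-timestamp>:<raw body>`, keyed with the webhook secret token; confirm the format in the Zoom webhook docs. The function names and sample values are hypothetical, and `openssl` is required.

```bash
# Hypothetical helper: hex HMAC-SHA256 of message $2 with key $1.
hmac_sha256_hex() {
  printf '%s' "$2" | openssl dgst -sha256 -hmac "$1" | sed 's/^.* //'
}

# Assumed format: v0=<hmac of "v0:<timestamp>:<raw body>">
expected_signature() {
  echo "v0=$(hmac_sha256_hex "$1" "v0:$2:$3")"
}

# Usage: check_signature <secret> <timestamp> <raw body> <received signature>
check_signature() {
  [ "$(expected_signature "$1" "$2" "$3")" = "$4" ]
}

# Round-trip demo with made-up values.
sig=$(expected_signature "demo-secret" "1700000000" '{"event":"demo"}')
check_signature "demo-secret" "1700000000" '{"event":"demo"}' "$sig" && echo "match"
```

Hash the raw body bytes, since re-serialized JSON can change the digest. This is for local debugging only: production handlers should use a constant-time comparison and keep the secret off the command line.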

## 6) Quick Probes

- `GET /v2/users/me` succeeds with the current token.
- A representative endpoint (e.g., list meetings) returns the expected schema.
- Errors arrive as JSON with an actionable code and message, not as an HTML page.

### Copy/Paste Validation Commands

```bash
# 1) Get S2S access token
curl -X POST "https://zoom.us/oauth/token" \
  -H "Authorization: Basic $(printf '%s:%s' "$ZOOM_CLIENT_ID" "$ZOOM_CLIENT_SECRET" | base64)" \
  -H "Content-Type: application/x-www-form-urlencoded" \
  -d "grant_type=account_credentials&account_id=$ZOOM_ACCOUNT_ID"

# 2) Validate token can access account context
curl -X GET "https://api.zoom.us/v2/users/me" \
  -H "Authorization: Bearer $ZOOM_ACCESS_TOKEN"

# 3) List meetings for current user (quick schema sanity)
curl -X GET "https://api.zoom.us/v2/users/me/meetings?page_size=30" \
  -H "Authorization: Bearer $ZOOM_ACCESS_TOKEN"
```

Expected: JSON responses with HTTP 200 (or clear JSON error codes), not HTML error pages.
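
That expectation can be checked automatically from the status code and content type. A minimal sketch, assuming API responses use `application/json`; `classify_response`, `probe`, and the result labels are hypothetical.

```bash
# Hypothetical helper: label a response from its status and content type.
# Assumption: API responses are served as application/json.
classify_response() {
  case "$1 $2" in
    "200 application/json"*) echo "ok" ;;
    *" application/json"*)   echo "api-error" ;;  # inspect the JSON error code
    *)                       echo "not-json" ;;   # e.g., an HTML error page
  esac
}

# Hypothetical helper: request a URL and classify the result.
probe() {
  local meta
  meta=$(curl -sS -o /dev/null -w '%{http_code} %{content_type}' \
    -H "Authorization: Bearer $ZOOM_ACCESS_TOKEN" "$1")
  classify_response "${meta%% *}" "${meta#* }"
}

classify_response 404 "text/html"   # prints: not-json
```

For a live check, run `probe "https://api.zoom.us/v2/users/me"`.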

## 7) Fast Decision Tree

- **401/invalid token** -> wrong OAuth flow, expired token, or missing scope.
- **404/not found** -> wrong endpoint path or API version, or wrong resource ID (type or encoding).
- **429 spikes** -> missing backoff or queueing strategy.

## 8) Common Integration Mixups

- The `join_url` returned by the REST API is a browser link, not a Meeting SDK join payload.
- The REST API creates and manages Zoom resources; the Meeting SDK and Video SDK are separate integration surfaces.
- If auth works but an operation fails, check scopes and resource ownership before debugging the endpoint.
