---
name: build-zoom-rest-api-app
description: "Reference skill for Zoom REST API. Use after choosing an API-based workflow when you need endpoint selection, resource-management patterns, OAuth requirements, rate-limit awareness, or API error debugging."
triggers:
  - "api call"
  - "rest api"
  - "api create meeting"
  - "api get meeting"
  - "api list meetings"
  - "api update meeting"
  - "api delete meeting"
  - "meeting endpoint"
  - "/v2/meetings"
  - "create user"
  - "zoom api"
  - "api endpoint"
  - "recordings api"
  - "users api"
  - "webinars api"
  - "server-to-server oauth"
  - "account_credentials"
  - "account id"
  - "invalid access token"
  - "does not contain scopes"
  - "access token is expired"
  - "webhook verification"
  - "crc"
  - "download_url"
---

# /build-zoom-rest-api-app

Background reference for deterministic server-side Zoom automation and resource management. Prefer `plan-zoom-product`, `plan-zoom-integration`, or `debug-zoom` first, then route here for endpoint-level detail.

# Zoom REST API

Guidance for building server-side integrations with the Zoom REST API, which provides 600+ endpoints for managing meetings, users, webinars, recordings, reports, and other Zoom platform resources.

- **Official Documentation**: https://developers.zoom.us/api-hub/
- **API Hub Reference**: https://developers.zoom.us/api-hub/meetings/
- **OpenAPI Inventories**: `https://developers.zoom.us/api-hub/<domain>/methods/endpoints.json`

## Quick Links

**New to Zoom REST API? Follow this path:**

1. **[API Architecture](concepts/api-architecture.md)** - Base URLs, regional URLs, `me` keyword, ID vs UUID, time formats
2. **[Authentication Flows](concepts/authentication-flows.md)** - OAuth setup (S2S, User, PKCE, Device Code)
3. **[Meeting URLs vs Meeting SDK](concepts/meeting-urls-and-sdk-joining.md)** - Stop mixing `join_url` with Meeting SDK
3. **[Meeting Lifecycle](examples/meeting-lifecycle.md)** - Create → Update → Start → End → Delete with webhooks
4. **[Rate Limiting Strategy](concepts/rate-limiting-strategy.md)** - Plan tiers, per-user limits, retry patterns

**Reference:**
- **[Meetings](references/meetings.md)** - Meeting CRUD, types, settings
- **[Users](references/users.md)** - User provisioning and management
- **[Recordings](references/recordings.md)** - Cloud recording access and download
- **[AI Services](references/ai-services.md)** - Scribe endpoint inventory and current AI Services path surface
- **[GraphQL Queries](examples/graphql-queries.md)** - Alternative query API (beta)
- **[Integrated Index](#integrated-index)** - Navigation section later in this file

Most domain files under `references/` are aligned to the official API Hub `endpoints.json` inventories. Treat those files as the local source of truth for method/path discovery.

**Having issues?**
- Start with preflight checks → [5-Minute Runbook](RUNBOOK.md)
- 401 Unauthorized → [Authentication Flows](concepts/authentication-flows.md) (check token expiry, scopes)
- 429 Too Many Requests → [Rate Limiting Strategy](concepts/rate-limiting-strategy.md)
- Error codes → [Common Errors](troubleshooting/common-errors.md)
- Pagination confusion → [Common Issues](troubleshooting/common-issues.md)
- Webhooks not arriving → [Webhook Server](examples/webhook-server.md)
- Forum-derived FAQs → [Forum Top Questions](troubleshooting/forum-top-questions.md)
- Token/scope failures → [Token + Scope Playbook](troubleshooting/token-scope-playbook.md)

**Building event-driven integrations?**
- [Webhook Server](examples/webhook-server.md) - Express.js server with CRC (challenge-response check) validation
- [Recording Pipeline](examples/recording-pipeline.md) - Auto-download via webhook events

## Quick Start

### Get an Access Token (Server-to-Server OAuth)

```bash
curl -X POST "https://zoom.us/oauth/token" \
  -H "Authorization: Basic $(echo -n 'CLIENT_ID:CLIENT_SECRET' | base64)" \
  -H "Content-Type: application/x-www-form-urlencoded" \
  -d "grant_type=account_credentials&account_id=ACCOUNT_ID"
```

Response:
```json
{
  "access_token": "eyJhbGciOiJIUzI1NiJ9...",
  "token_type": "bearer",
  "expires_in": 3600,
  "scope": "meeting:read meeting:write user:read"
}
```
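
Because `expires_in` is 3600 seconds, one token can serve many calls. A minimal caching sketch, assuming `requestToken` is your own function that resolves to the JSON response above; `createTokenCache`, `skewSeconds`, and `now` are hypothetical names, and the 60-second safety margin is an arbitrary choice:

```javascript
// Hypothetical helper: reuse a token until shortly before it expires.
function createTokenCache(requestToken, { skewSeconds = 60, now = Date.now } = {}) {
  let accessToken = null;
  let expiresAt = 0; // Epoch milliseconds after which a new token is requested

  return async function getToken() {
    if (accessToken === null || now() >= expiresAt) {
      const response = await requestToken();
      accessToken = response.access_token;
      // Refresh early so in-flight requests do not carry an expired token
      expiresAt = now() + (response.expires_in - skewSeconds) * 1000;
    }
    return accessToken;
  };
}
```

Call `await getToken()` before each API request instead of storing the token yourself.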

### Create a Meeting

```bash
curl -X POST "https://api.zoom.us/v2/users/HOST_USER_ID/meetings" \
  -H "Authorization: Bearer ACCESS_TOKEN" \
  -H "Content-Type: application/json" \
  -d '{
    "topic": "Team Standup",
    "type": 2,
    "start_time": "2025-03-15T10:00:00Z",
    "duration": 30,
    "settings": {
      "join_before_host": false,
      "waiting_room": true
    }
  }'
```

For S2S OAuth, use an explicit host user ID or email in the path. Do not use `me`.

### List Users with Pagination

```bash
curl "https://api.zoom.us/v2/users?page_size=300&status=active" \
  -H "Authorization: Bearer ACCESS_TOKEN"
```
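
That request returns only the first page. A sketch of walking every page with `next_page_token`, assuming Node.js 18+ (global `fetch`) and a response body with a `users` array and an empty `next_page_token` on the last page; `listAllUsers` and `fetchImpl` are hypothetical names:

```javascript
// Hypothetical helper: collect active users across all pages.
async function listAllUsers(accessToken, fetchImpl = fetch) {
  const users = [];
  let nextPageToken = '';

  do {
    const url = new URL('https://api.zoom.us/v2/users');
    url.searchParams.set('page_size', '300');
    url.searchParams.set('status', 'active');
    if (nextPageToken) url.searchParams.set('next_page_token', nextPageToken);

    const res = await fetchImpl(url, {
      headers: { Authorization: `Bearer ${accessToken}` },
    });
    if (!res.ok) throw new Error(`List users failed: HTTP ${res.status}`);

    // Assumed response shape: { users: [...], next_page_token: '...' }
    const page = await res.json();
    users.push(...page.users);
    nextPageToken = page.next_page_token;
  } while (nextPageToken); // An empty or missing token marks the last page

  return users;
}
```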

## Base URL

```
https://api.zoom.us/v2
```

### Regional Base URLs

The `api_url` field in OAuth token responses indicates the user's region. Use regional URLs for data residency compliance:

| Region | URL |
|--------|-----|
| Global (default) | `https://api.zoom.us/v2` |
| Australia | `https://api-au.zoom.us/v2` |
| Canada | `https://api-ca.zoom.us/v2` |
| European Union | `https://api-eu.zoom.us/v2` |
| India | `https://api-in.zoom.us/v2` |
| Saudi Arabia | `https://api-sa.zoom.us/v2` |
| Singapore | `https://api-sg.zoom.us/v2` |
| United Kingdom | `https://api-uk.zoom.us/v2` |
| United States | `https://api-us.zoom.us/v2` |

**Note:** You can always use the global URL `https://api.zoom.us` regardless of the `api_url` value.
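
A minimal sketch of choosing the base URL from the token response, assuming `api_url` is an absolute URL that may be absent; `resolveBaseUrl` is a hypothetical name:

```javascript
const GLOBAL_API_URL = 'https://api.zoom.us';

// Hypothetical helper: prefer the regional host, fall back to the global one.
function resolveBaseUrl(tokenResponse) {
  // Keep only scheme + host so a trailing slash or path cannot duplicate /v2
  const { origin } = new URL(tokenResponse.api_url || GLOBAL_API_URL);
  return `${origin}/v2`;
}

resolveBaseUrl({ api_url: 'https://api-eu.zoom.us' }); // 'https://api-eu.zoom.us/v2'
resolveBaseUrl({}); // 'https://api.zoom.us/v2'
```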

## Key Features

| Feature | Description |
|---------|-------------|
| **Meeting Management** | Create, read, update, delete meetings with full scheduling control |
| **User Provisioning** | Automated user lifecycle (create, update, deactivate, delete) |
| **Webinar Operations** | Webinar CRUD, registrant management, panelist control |
| **Cloud Recordings** | List, download, delete recordings with file-type filtering |
| **Reports & Analytics** | Usage reports, participant data, daily statistics |
| **Team Chat** | Channel management, messaging, chatbot integration |
| **Zoom Phone** | Call management, voicemail, call routing |
| **Zoom Rooms** | Room management, device control, scheduling |
| **Webhooks** | Real-time event notifications for 100+ event types |
| **WebSockets** | Persistent event streaming without public endpoints |
| **GraphQL (Beta)** | Single-endpoint flexible queries at `v3/graphql` |
| **AI Companion** | Meeting summaries, transcripts, AI-generated content |
| **AI Services / Scribe** | File and archive transcription via Build-platform JWT-authenticated endpoints |

## Prerequisites

- Zoom account (Free tier has API access with lower rate limits)
- App registered on [Zoom App Marketplace](https://marketplace.zoom.us/)
- OAuth credentials (Server-to-Server OAuth or User OAuth)
- Appropriate scopes for target endpoints

> **Need help with authentication?** See the **[zoom-oauth](../oauth/SKILL.md)** skill for complete OAuth flow implementation.

## Critical Gotchas and Best Practices

### ⚠️ JWT App Type is Deprecated

The JWT app type is deprecated. Migrate to **Server-to-Server OAuth**. The deprecation covers only the Marketplace "JWT" app type used for REST API access; it does NOT affect the JWT token signatures used in Video SDK.

```javascript
// OLD (JWT app type - DEPRECATED)
const token = jwt.sign({ iss: apiKey, exp: expiry }, apiSecret);

// NEW (Server-to-Server OAuth)
const token = await getServerToServerToken(accountId, clientId, clientSecret);
```
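
One possible shape for `getServerToServerToken`, mirroring the Quick Start curl request. This is a sketch that assumes Node.js 18+ (global `fetch`); the `fetchImpl` parameter is a hypothetical addition that makes it testable:

```javascript
// Sketch: exchange S2S OAuth app credentials for an access token.
// fetchImpl is a hypothetical parameter that defaults to the global fetch.
async function getServerToServerToken(accountId, clientId, clientSecret, fetchImpl = fetch) {
  const basic = Buffer.from(`${clientId}:${clientSecret}`).toString('base64');

  const res = await fetchImpl('https://zoom.us/oauth/token', {
    method: 'POST',
    headers: {
      Authorization: `Basic ${basic}`,
      'Content-Type': 'application/x-www-form-urlencoded',
    },
    body: new URLSearchParams({
      grant_type: 'account_credentials',
      account_id: accountId,
    }).toString(),
  });
  if (!res.ok) throw new Error(`Token request failed: HTTP ${res.status}`);

  const { access_token: accessToken } = await res.json();
  return accessToken;
}
```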

### ⚠️ The `me` Keyword Rules

- **User-level OAuth apps**: MUST use `me` instead of `userId` (otherwise: invalid token error)
- **Server-to-Server OAuth apps**: MUST NOT use `me` — provide the actual `userId` or email
- **Account-level OAuth apps**: Can use either `me` or `userId`
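
These rules can be centralized in one place so a wrong path fails locally rather than at the API. A minimal sketch; `userPathSegment` and the labels `'user'`, `'s2s'`, and `'account'` are hypothetical, not Zoom identifiers:

```javascript
// Hypothetical helper: pick the {userId} path segment for each app type.
function userPathSegment(appType, userId) {
  switch (appType) {
    case 'user':
      return 'me'; // User-level OAuth must use `me`
    case 's2s':
      if (!userId || userId === 'me') {
        throw new Error('S2S OAuth requires an explicit userId or email');
      }
      return encodeURIComponent(userId);
    case 'account':
      return userId ? encodeURIComponent(userId) : 'me'; // Either form is allowed
    default:
      throw new Error(`Unknown app type: ${appType}`);
  }
}

const meetingsPath = `/users/${userPathSegment('s2s', 'host@example.com')}/meetings`;
// '/users/host%40example.com/meetings'
```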

### ⚠️ Meeting ID vs UUID — Double Encoding

UUIDs that begin with `/` or contain `//` must be **double URL-encoded**:

```javascript
// UUID: /abc==
// Single encode: %2Fabc%3D%3D
// Double encode: %252Fabc%253D%253D  ← USE THIS

const uuid = '/abc==';
const encoded = encodeURIComponent(encodeURIComponent(uuid));
const url = `https://api.zoom.us/v2/meetings/${encoded}`;
```
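
When UUIDs arrive at runtime (for example, from webhooks), the rule has to be applied conditionally. A small sketch that assumes single encoding is sufficient for all other UUIDs; `encodeMeetingUuid` is a hypothetical name:

```javascript
// Hypothetical helper: double-encode only the UUIDs that need it.
function encodeMeetingUuid(meetingUuid) {
  const once = encodeURIComponent(meetingUuid);
  const needsDouble = meetingUuid.startsWith('/') || meetingUuid.includes('//');
  // Assumption: every other UUID is safe with a single encoding pass
  return needsDouble ? encodeURIComponent(once) : once;
}

encodeMeetingUuid('/abc=='); // '%252Fabc%253D%253D'
encodeMeetingUuid('abc=='); // 'abc%3D%3D'
```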

### ⚠️ Time Formats

- `yyyy-MM-ddTHH:mm:ssZ` — **UTC time** (note the `Z` suffix)
- `yyyy-MM-ddTHH:mm:ss` — **Local time** (no `Z`, uses `timezone` field)
- Some report APIs only accept UTC. Check the API reference for each endpoint.
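
JavaScript's `toISOString()` includes milliseconds, which neither format has. A sketch that produces both forms; `toZoomUtc` and `localSchedule` are hypothetical names, and the IANA-style `timezone` value is an assumption to check against the endpoint reference:

```javascript
// Hypothetical helper: yyyy-MM-ddTHH:mm:ssZ (UTC, milliseconds removed).
function toZoomUtc(date) {
  return date.toISOString().replace(/\.\d{3}Z$/, 'Z');
}

// Hypothetical helper: local wall-clock time paired with the timezone field.
function localSchedule(localDateTime, timezone) {
  if (!/^\d{4}-\d{2}-\d{2}T\d{2}:\d{2}:\d{2}$/.test(localDateTime)) {
    throw new Error('Expected yyyy-MM-ddTHH:mm:ss with no Z suffix');
  }
  return { start_time: localDateTime, timezone };
}

toZoomUtc(new Date(Date.UTC(2025, 2, 15, 10))); // '2025-03-15T10:00:00Z'
localSchedule('2025-03-15T10:00:00', 'America/Los_Angeles'); // Assumed timezone format
```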

### ⚠️ Rate Limits Are Per-Account, Not Per-App

All apps on the same Zoom account **share** rate limits, so one heavy app can exhaust the quota for the others. Limits also vary by endpoint, so monitor the `X-RateLimit-Remaining` response header instead of waiting for a 429.
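
A minimal sketch of header monitoring plus exponential backoff on 429, assuming Node.js 18+ (global `fetch`); `fetchWithBackoff`, its options, and their default values are hypothetical:

```javascript
const sleep = (ms) => new Promise((resolve) => setTimeout(resolve, ms));

// Hypothetical helper: warn on low quota, retry 429 responses with backoff.
async function fetchWithBackoff(url, options = {}, config = {}) {
  const {
    maxRetries = 5, // Assumed defaults; tune for your workload
    baseDelayMs = 500,
    lowWaterMark = 10,
    fetchImpl = fetch,
    wait = sleep,
  } = config;

  for (let attempt = 0; ; attempt++) {
    const res = await fetchImpl(url, options);

    const remaining = res.headers.get('X-RateLimit-Remaining');
    if (remaining !== null && Number(remaining) < lowWaterMark) {
      console.warn(`Zoom quota low: ${remaining} requests remaining`);
    }

    // Return anything other than a 429, or the last 429 once retries run out
    if (res.status !== 429 || attempt >= maxRetries) return res;
    await wait(baseDelayMs * 2 ** attempt); // 500, 1000, 2000 ms, ...
  }
}
```

Backoff helps with per-second limits; it will not clear a daily limit, so callers still need to handle a final 429.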

### ⚠️ Per-User Daily Limits

Meeting and webinar create/update operations are limited to **100 per day per user** (resets at 00:00 UTC). For bulk jobs, distribute the operations across multiple host users.
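
One way to spread bulk meeting creation is to give each request to the host with the most quota left and defer the overflow to the next UTC day. This is a sketch that assumes you track today's usage yourself; `assignHosts` and `usedToday` are hypothetical names:

```javascript
const DAILY_LIMIT_PER_USER = 100;

// Hypothetical helper: usedToday maps host ID -> operations already made today.
function assignHosts(requests, hosts, usedToday = {}) {
  const remaining = new Map(
    hosts.map((host) => [host, DAILY_LIMIT_PER_USER - (usedToday[host] ?? 0)])
  );
  const assigned = [];
  const deferred = []; // Retry these after the 00:00 UTC reset

  for (const request of requests) {
    // Pick the host with the most remaining quota
    let best = null;
    for (const host of hosts) {
      const left = remaining.get(host);
      if (left > 0 && (best === null || left > remaining.get(best))) best = host;
    }

    if (best === null) {
      deferred.push(request);
    } else {
      remaining.set(best, remaining.get(best) - 1);
      assigned.push({ host: best, request });
    }
  }
  return { assigned, deferred };
}
```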

### ⚠️ Download URLs Require Auth and Follow Redirects

Recording `download_url` values require Bearer token authentication and may redirect. Always follow redirects:

```bash
curl -L -H "Authorization: Bearer ACCESS_TOKEN" "https://zoom.us/rec/download/..."
```
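
A rough Node.js equivalent that streams the file to disk rather than buffering it in memory, assuming Node.js 18+ (global `fetch`); `downloadRecording`, `destPath`, and `fetchImpl` are hypothetical names:

```javascript
const { createWriteStream } = require('node:fs');
const { pipeline } = require('node:stream/promises');

// Hypothetical helper: save a recording download_url to destPath.
async function downloadRecording(downloadUrl, accessToken, destPath, fetchImpl = fetch) {
  const res = await fetchImpl(downloadUrl, {
    headers: { Authorization: `Bearer ${accessToken}` },
    redirect: 'follow', // The default for fetch, stated explicitly here
  });
  if (!res.ok) throw new Error(`Download failed: HTTP ${res.status}`);

  // The response body is async-iterable, so pipeline can copy it chunk by chunk
  await pipeline(res.body, createWriteStream(destPath));
}
```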

### Use Webhooks Instead of Polling

```javascript
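const express = require('express');

const app = express();
app.use(express.json()); // Parses JSON payloads into req.body

// DON'T: Poll every minute (wastes API quota)
// setInterval(() => getMeetings(), 60000);

// DO: Receive webhook events in real time
app.post('/webhook', (req, res) => {
  if (req.body.event === 'meeting.started') {
    handleMeetingStarted(req.body.payload); // Your own event handler
  }
  res.status(200).send();
});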
```
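
The handler above accepts any caller; a production endpoint also needs CRC validation and signature verification. A sketch of both using HMAC-SHA256. The `plainToken`/`encryptedToken` fields, the `v0:{timestamp}:{body}` message format, and the header names in the comments are assumptions to confirm in [Webhook Server](examples/webhook-server.md); the function names are hypothetical:

```javascript
const { createHmac, timingSafeEqual } = require('node:crypto');

const hmacHex = (secretToken, message) =>
  createHmac('sha256', secretToken).update(message).digest('hex');

// Hypothetical helper: response body for the CRC challenge (assumed field names).
function buildCrcResponse(plainToken, secretToken) {
  return { plainToken, encryptedToken: hmacHex(secretToken, plainToken) };
}

// Hypothetical helper. Assumed headers: x-zm-request-timestamp, x-zm-signature.
function isValidSignature(rawBody, timestamp, signature, secretToken) {
  const digest = hmacHex(secretToken, `v0:${timestamp}:${rawBody}`);
  const expected = Buffer.from(`v0=${digest}`);
  const received = Buffer.from(String(signature));
  // timingSafeEqual throws on unequal lengths, so compare lengths first
  return expected.length === received.length && timingSafeEqual(expected, received);
}
```

Verify against the raw request body where possible, since re-serializing parsed JSON can change the bytes that were signed.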

> **Webhook setup details:** See the **[zoom-webhooks](../webhooks/SKILL.md)** skill for comprehensive webhook implementation.

## Complete Documentation Library

This skill includes comprehensive guides organized by category:

### Core Concepts
- **[API Architecture](concepts/api-architecture.md)** - REST design, base URLs, regional routing, `me` keyword, ID vs UUID, time formats
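- **[Authentication Flows](concepts/authentication-flows.md)** - All OAuth flows (S2S, User, PKCE, Device Code)
- **[Meeting URLs vs Meeting SDK](concepts/meeting-urls-and-sdk-joining.md)** - `join_url` compared with Meeting SDK joining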
- **[Rate Limiting Strategy](concepts/rate-limiting-strategy.md)** - Limits by plan, retry patterns, request queuing

### Complete Examples
- **[Meeting Lifecycle](examples/meeting-lifecycle.md)** - Full Create → Update → Start → End → Delete flow with webhook events
- **[User Management](examples/user-management.md)** - CRUD users, list with pagination, bulk operations
- **[Recording Pipeline](examples/recording-pipeline.md)** - Download recordings via webhooks + API
- **[Webhook Server](examples/webhook-server.md)** - Express.js server with CRC validation and signature verification
- **[GraphQL Queries](examples/graphql-queries.md)** - GraphQL queries, mutations, cursor pagination

### Troubleshooting
- **[Common Errors](troubleshooting/common-errors.md)** - HTTP status codes, Zoom error codes, error response formats
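- **[Common Issues](troubleshooting/common-issues.md)** - Rate limits, token refresh, pagination pitfalls, gotchas
- **[Forum Top Questions](troubleshooting/forum-top-questions.md)** - Forum-derived FAQs
- **[Token + Scope Playbook](troubleshooting/token-scope-playbook.md)** - Token and scope failures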

### References (39 files covering all Zoom API domains)

#### Core APIs
- **[references/meetings.md](references/meetings.md)** - Meeting CRUD, types, settings
- **[references/users.md](references/users.md)** - User provisioning, types, scopes
- **[references/webinars.md](references/webinars.md)** - Webinar management, registrants
- **[references/recordings.md](references/recordings.md)** - Cloud recording access
- **[references/reports.md](references/reports.md)** - Usage reports, analytics
- **[references/accounts.md](references/accounts.md)** - Account management

#### Communication
- **[references/team-chat.md](references/team-chat.md)** - Team Chat messaging
- **[references/chatbot.md](references/chatbot.md)** - Interactive chatbots
- **[references/phone.md](references/phone.md)** - Zoom Phone
- **[references/mail.md](references/mail.md)** - Zoom Mail
- **[references/calendar.md](references/calendar.md)** - Zoom Calendar

#### Infrastructure
- **[references/rooms.md](references/rooms.md)** - Zoom Rooms
- **[references/scim2.md](references/scim2.md)** - SCIM 2.0 provisioning APIs
- **[references/rate-limits.md](references/rate-limits.md)** - Rate limit details
- **[references/qss.md](references/qss.md)** - Quality of Service Subscription

#### Advanced
- **[references/graphql.md](references/graphql.md)** - GraphQL API (beta)
- **[references/ai-companion.md](references/ai-companion.md)** - AI features
- **[references/authentication.md](references/authentication.md)** - Auth reference
- **[references/openapi.md](references/openapi.md)** - OpenAPI specs, Postman, code generation

#### Additional API Domains
- **[references/events.md](references/events.md)** - Events and event platform APIs
- **[references/scheduler.md](references/scheduler.md)** - Zoom Scheduler APIs
- **[references/tasks.md](references/tasks.md)** - Tasks APIs
- **[references/whiteboard.md](references/whiteboard.md)** - Whiteboard APIs
- **[references/video-management.md](references/video-management.md)** - Video management APIs
- **[references/video-sdk-api.md](references/video-sdk-api.md)** - Video SDK REST APIs
- **[references/marketplace-apps.md](references/marketplace-apps.md)** - Marketplace app management
- **[references/commerce.md](references/commerce.md)** - Commerce and billing APIs
- **[references/contact-center.md](references/contact-center.md)** - Contact Center APIs
- **[references/quality-management.md](references/quality-management.md)** - Quality management APIs
- **[references/workforce-management.md](references/workforce-management.md)** - Workforce management APIs
- **[references/healthcare.md](references/healthcare.md)** - Healthcare APIs
- **[references/auto-dialer.md](references/auto-dialer.md)** - Auto dialer APIs
- **[references/number-management.md](references/number-management.md)** - Number management APIs
- **[references/revenue-accelerator.md](references/revenue-accelerator.md)** - Revenue Accelerator APIs
- **[references/virtual-agent.md](references/virtual-agent.md)** - Virtual Agent APIs
- **[references/cobrowse-sdk-api.md](references/cobrowse-sdk-api.md)** - Cobrowse SDK APIs
- **[references/crc.md](references/crc.md)** - Cloud Room Connector APIs
- **[references/clips.md](references/clips.md)** - Clips APIs
- **[references/zoom-docs.md](references/zoom-docs.md)** - Zoom docs and source references

## Sample Repositories

### Official (by Zoom)

| Type | Repository |
|------|------------|
| OAuth Sample | [oauth-sample-app](https://github.com/zoom/oauth-sample-app) |
| S2S OAuth Starter | [server-to-server-oauth-starter-api](https://github.com/zoom/server-to-server-oauth-starter-api) |
| User OAuth | [user-level-oauth-starter](https://github.com/zoom/user-level-oauth-starter) |
| S2S Token | [server-to-server-oauth-token](https://github.com/zoom/server-to-server-oauth-token) |
| Rivet Library | [rivet-javascript](https://github.com/zoom/rivet-javascript) |
| WebSocket Sample | [websocket-js-sample](https://github.com/zoom/websocket-js-sample) |
| Webhook Sample | [webhook-sample-node.js](https://github.com/zoom/webhook-sample-node.js) |
| Python S2S | [server-to-server-python-sample](https://github.com/zoom/server-to-server-python-sample) |

## Resources

- **API Reference**: https://developers.zoom.us/api-hub/
- **GraphQL Playground**: https://nws.zoom.us/graphql/playground
- **Postman Collection**: https://marketplace.zoom.us/docs/api-reference/postman
- **Developer Forum**: https://devforum.zoom.us/
- **Changelog**: https://developers.zoom.us/changelog/
- **Status Page**: https://status.zoom.us/

---

**Need help?** Start with the Integrated Index section below for complete navigation.

---

## Integrated Index

_This section was migrated from `SKILL.md`._

## Quick Start Path

**If you're new to the Zoom REST API, follow this order:**

1. **Run preflight checks first** → [RUNBOOK.md](RUNBOOK.md)

2. **Understand the API design** → [concepts/api-architecture.md](concepts/api-architecture.md)
   - Base URLs, regional endpoints, `me` keyword rules
   - Meeting ID vs UUID, double-encoding, time formats

3. **Set up authentication** → [concepts/authentication-flows.md](concepts/authentication-flows.md)
   - Server-to-Server OAuth (backend automation)
   - User OAuth with PKCE (user-facing apps)
   - Cross-reference: [zoom-oauth](../oauth/SKILL.md)

4. **Create your first meeting** → [examples/meeting-lifecycle.md](examples/meeting-lifecycle.md)
   - Full CRUD with curl and Node.js examples
   - Webhook event integration

5. **Handle rate limits** → [concepts/rate-limiting-strategy.md](concepts/rate-limiting-strategy.md)
   - Plan-based limits, retry patterns, request queuing

6. **Set up webhooks** → [examples/webhook-server.md](examples/webhook-server.md)
   - CRC validation, signature verification, event handling

7. **Troubleshoot issues** → [troubleshooting/common-issues.md](troubleshooting/common-issues.md)
   - Token refresh, pagination pitfalls, common gotchas

---

## Documentation Structure

```
rest-api/
├── SKILL.md                              # This file - overview, quick start, navigation
├── RUNBOOK.md                            # 5-minute preflight checks
│
├── concepts/                             # Core architectural concepts
│   ├── api-architecture.md              # REST design, URLs, IDs, time formats
│   ├── authentication-flows.md          # OAuth flows (S2S, User, PKCE, Device)
│   ├── meeting-urls-and-sdk-joining.md  # join_url vs Meeting SDK
│   └── rate-limiting-strategy.md        # Limits by plan, retry, queuing
│
├── examples/                             # Complete working code
│   ├── meeting-lifecycle.md             # Create→Update→Start→End→Delete
│   ├── user-management.md               # CRUD users, pagination, bulk ops
│   ├── recording-pipeline.md            # Download recordings via webhooks
│   ├── webhook-server.md                # Express.js CRC + signature verification
│   └── graphql-queries.md               # GraphQL queries, mutations, pagination
│
├── troubleshooting/                      # Problem solving
│   ├── common-errors.md                 # HTTP codes, Zoom error codes table
│   ├── common-issues.md                 # Rate limits, tokens, pagination pitfalls
│   ├── forum-top-questions.md           # Forum-derived FAQs
│   └── token-scope-playbook.md          # Token and scope failures
│
└── references/                           # 39 domain-specific reference files
    ├── authentication.md                # Auth methods reference
    ├── meetings.md                      # Meeting endpoints
    ├── users.md                         # User management endpoints
    ├── webinars.md                      # Webinar endpoints
    ├── recordings.md                    # Cloud recording endpoints
    ├── reports.md                       # Reports & analytics
    ├── accounts.md                      # Account management
    ├── rate-limits.md                   # Rate limit details
    ├── graphql.md                       # GraphQL API (beta)
    ├── zoom-team-chat.md                     # Team Chat messaging
    ├── chatbot.md                       # Chatbot integration
    ├── phone.md                         # Zoom Phone
    ├── rooms.md                         # Zoom Rooms
    ├── calendar.md                      # Zoom Calendar
    ├── mail.md                          # Zoom Mail
    ├── ai-companion.md                  # AI features
    ├── openapi.md                       # OpenAPI specs
    ├── qss.md                           # Quality of Service
    ├── contact-center.md                # Contact Center
    ├── events.md                        # Zoom Events
    ├── whiteboard.md                    # Whiteboard
    ├── clips.md                         # Zoom Clips
    ├── scheduler.md                     # Scheduler
    ├── scim2.md                         # SCIM 2.0
    ├── marketplace-apps.md              # App management
    ├── zoom-video-sdk-api.md                 # Video SDK REST
    └── ... (39 total files)
```

---

## By Use Case

### I want to create and manage meetings
1. [API Architecture](concepts/api-architecture.md) - Base URL, time formats
2. [Meeting Lifecycle](examples/meeting-lifecycle.md) - Full CRUD + webhook events
3. [Meetings Reference](references/meetings.md) - All endpoints, types, settings

### I want to manage users programmatically
1. [User Management](examples/user-management.md) - CRUD, pagination, bulk ops
2. [Users Reference](references/users.md) - Endpoints, user types, scopes

### I want to download recordings automatically
1. [Recording Pipeline](examples/recording-pipeline.md) - Webhook-triggered downloads
2. [Recordings Reference](references/recordings.md) - File types, download auth

### I want to receive real-time events
1. [Webhook Server](examples/webhook-server.md) - CRC validation, signature check
2. Cross-reference: [zoom-webhooks](../webhooks/SKILL.md) for comprehensive webhook docs
3. Cross-reference: [zoom-websockets](../websockets/SKILL.md) for WebSocket events

### I want to use GraphQL instead of REST
1. [GraphQL Queries](examples/graphql-queries.md) - Queries, mutations, pagination
2. [GraphQL Reference](references/graphql.md) - Available entities, scopes, rate limits

### I want to set up authentication
1. [Authentication Flows](concepts/authentication-flows.md) - All OAuth methods
2. Cross-reference: [zoom-oauth](../oauth/SKILL.md) for full OAuth implementation

### I'm hitting rate limits
1. [Rate Limiting Strategy](concepts/rate-limiting-strategy.md) - Limits by plan, strategies
2. [Rate Limits Reference](references/rate-limits.md) - Detailed tables
3. [Common Issues](troubleshooting/common-issues.md) - Practical solutions

### I'm getting errors
1. [Common Errors](troubleshooting/common-errors.md) - Error code tables
2. [Common Issues](troubleshooting/common-issues.md) - Diagnostic workflow

### I want to build webinars
1. [Webinars Reference](references/webinars.md) - Endpoints, types, registrants
2. [Meeting Lifecycle](examples/meeting-lifecycle.md) - Similar patterns apply

### I want to integrate Zoom Phone
1. [Phone Reference](references/phone.md) - Phone API endpoints
2. [Rate Limiting Strategy](concepts/rate-limiting-strategy.md) - Separate Phone rate limits

---

## Most Critical Documents

### 1. API Architecture (FOUNDATION)
**[concepts/api-architecture.md](concepts/api-architecture.md)**

Essential knowledge before making any API call:
- Base URLs and regional endpoints
- The `me` keyword rules (different per app type!)
- Meeting ID vs UUID double-encoding
- ISO 8601 time formats (UTC vs local)
- Download URL authentication

### 2. Rate Limiting Strategy (MOST COMMON PRODUCTION ISSUE)
**[concepts/rate-limiting-strategy.md](concepts/rate-limiting-strategy.md)**

Rate limits are per-account, shared across all apps:
- Free: 4/sec Light, 2/sec Medium, 1/sec Heavy
- Pro: 30/sec Light, 20/sec Medium, 10/sec Heavy
- Business+: 80/sec Light, 60/sec Medium, 40/sec Heavy
- Per-user: 100 meeting create/update operations per day
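
The per-second figures translate into a minimum gap between requests. A sketch of fixed-interval pacing for a single process, assuming it has the whole account quota to itself; `createPacer` and the plan/category keys are hypothetical names:

```javascript
// Requests per second, taken from the list above (keys are hypothetical).
const LIMITS_PER_SECOND = {
  free: { light: 4, medium: 2, heavy: 1 },
  pro: { light: 30, medium: 20, heavy: 10 },
  business: { light: 80, medium: 60, heavy: 40 },
};

// Hypothetical helper: each call reserves the next slot and returns how long to wait.
function createPacer(plan, category, now = Date.now) {
  const intervalMs = 1000 / LIMITS_PER_SECOND[plan][category];
  let nextSlot = 0;

  return function reserveDelayMs() {
    const current = now();
    const slot = Math.max(current, nextSlot); // No wait if the pacer has been idle
    nextSlot = slot + intervalMs;
    return slot - current;
  };
}
```

On the Free plan, three back-to-back Light calls get delays of 0, 250, and 500 ms. If other apps share the account, budget below these ceilings.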

### 3. Meeting Lifecycle (MOST COMMON TASK)
**[examples/meeting-lifecycle.md](examples/meeting-lifecycle.md)**

Complete CRUD with webhook integration — the pattern most developers need first.

---

## Key Learnings

### Critical Discoveries

1. **JWT app type is deprecated** — use Server-to-Server OAuth
   - The JWT *app type* on Marketplace is deprecated, NOT JWT token signatures
   - See: [Authentication Flows](concepts/authentication-flows.md)

2. **`me` keyword behaves differently by app type**
   - User OAuth: MUST use `me`
   - S2S OAuth: MUST NOT use `me`
   - See: [API Architecture](concepts/api-architecture.md)

3. **Rate limiting is nuanced (don’t assume a single global rule)**
   - Limits can vary by endpoint and may be enforced at account/app/user levels
   - Treat quotas as potentially shared across your account and implement backoff
   - Monitor rate limit response headers (for example `X-RateLimit-Remaining`)
   - See: [Rate Limiting Strategy](concepts/rate-limiting-strategy.md)

4. **100 meeting create/update operations per user per day**
   - This is a hard per-user limit, separate from the per-second rate limits
   - Distribute across host users for bulk operations
   - See: [Rate Limiting Strategy](concepts/rate-limiting-strategy.md)

5. **UUID double-encoding is required for certain UUIDs**
   - UUIDs starting with `/` or containing `//` must be double-encoded
   - See: [API Architecture](concepts/api-architecture.md)

6. **Pagination: use `next_page_token`, not `page_number`**
   - `page_number` is legacy and being phased out
   - `next_page_token` is the recommended approach
   - See: [Common Issues](troubleshooting/common-issues.md)

7. **GraphQL is at `/v3/graphql`, not `/v2/`**
   - Single endpoint, cursor-based pagination
   - Rate limits apply per-field (each field = one REST equivalent)
   - See: [GraphQL Queries](examples/graphql-queries.md)
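
To illustrate the GraphQL point, a minimal client sketch. It assumes Node.js 18+, the host `api.zoom.us`, and the standard GraphQL `{ data, errors }` response envelope; `zoomGraphql` and `fetchImpl` are hypothetical names, and the schema fields are left to the caller:

```javascript
// Assumption: the v3 GraphQL path is served from the global API host.
const GRAPHQL_URL = 'https://api.zoom.us/v3/graphql';

// Hypothetical helper: every query goes to the same endpoint via POST.
async function zoomGraphql(accessToken, query, variables = {}, fetchImpl = fetch) {
  const res = await fetchImpl(GRAPHQL_URL, {
    method: 'POST',
    headers: {
      Authorization: `Bearer ${accessToken}`,
      'Content-Type': 'application/json',
    },
    body: JSON.stringify({ query, variables }),
  });
  if (!res.ok) throw new Error(`GraphQL request failed: HTTP ${res.status}`);

  // GraphQL can report errors inside an HTTP 200 response
  const { data, errors } = await res.json();
  if (errors && errors.length > 0) {
    throw new Error(errors.map((e) => e.message).join('; '));
  }
  return data;
}
```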

---

## Quick Reference

### "401 Unauthorized"
→ [Authentication Flows](concepts/authentication-flows.md) - Token expired or wrong scopes

### "429 Too Many Requests"
→ [Rate Limiting Strategy](concepts/rate-limiting-strategy.md) - Check headers for reset time

### "Invalid token" when using userId
→ [API Architecture](concepts/api-architecture.md) - User OAuth apps must use `me`

### "How do I paginate results?"
→ [Common Issues](troubleshooting/common-issues.md) - Use `next_page_token`

### "Webhooks not arriving"
→ [Webhook Server](examples/webhook-server.md) - CRC validation required

### "Recording download fails"
→ [Recording Pipeline](examples/recording-pipeline.md) - Bearer auth + follow redirects

### "How do I create a meeting?"
→ [Meeting Lifecycle](examples/meeting-lifecycle.md) - Full working examples

---

## Related Skills

| Skill | Use When |
|-------|----------|
| **[zoom-oauth](../oauth/SKILL.md)** | Implementing OAuth flows, token management |
| **[zoom-webhooks](../webhooks/SKILL.md)** | Deep webhook implementation, event catalog |
| **[zoom-websockets](../websockets/SKILL.md)** | WebSocket event streaming |
| **[zoom-general](../general/SKILL.md)** | Cross-product patterns, community repos |

---

**Based on Zoom REST API v2 (current) and GraphQL v3 (beta)**

## Environment Variables

- See [references/environment-variables.md](references/environment-variables.md) for standardized `.env` keys and where to find each value.
