# API Architecture

Core design patterns for the Zoom REST API — base URLs, regional routing, identifiers, time formats, and request conventions.

## Base URL

All REST requests use HTTPS with the API version (`/v2`) in the path:

```
https://api.zoom.us/v2/
```

**GraphQL** uses a separate versioned endpoint:

```
https://api.zoom.us/v3/graphql
```

## Regional Base URLs

The OAuth token response includes an `api_url` field indicating the user's data region. Use this for data residency compliance:

```json
{
  "access_token": "eyJ...",
  "api_url": "https://api-eu.zoom.us"
}
```

Construct your regional base URL by appending `/v2/`:

| Region | API URL | Base URL |
|--------|---------|----------|
| Global (default) | `https://api.zoom.us` | `https://api.zoom.us/v2` |
| Australia | `https://api-au.zoom.us` | `https://api-au.zoom.us/v2` |
| Canada | `https://api-ca.zoom.us` | `https://api-ca.zoom.us/v2` |
| European Union | `https://api-eu.zoom.us` | `https://api-eu.zoom.us/v2` |
| India | `https://api-in.zoom.us` | `https://api-in.zoom.us/v2` |
| Saudi Arabia | `https://api-sa.zoom.us` | `https://api-sa.zoom.us/v2` |
| Singapore | `https://api-sg.zoom.us` | `https://api-sg.zoom.us/v2` |
| United Kingdom | `https://api-uk.zoom.us` | `https://api-uk.zoom.us/v2` |
| United States | `https://api-us.zoom.us` | `https://api-us.zoom.us/v2` |
| Vanity account | `https://{vanity}.zoom.us` | `https://{vanity}.zoom.us/v2` |

**Important:** The global URL `https://api.zoom.us` works regardless of the user's region. Regional URLs exist for data residency compliance and are otherwise optional.

### Node.js — Dynamic Base URL from Token

```javascript
async function getZoomClient(accountId, clientId, clientSecret) {
  const credentials = Buffer.from(`${clientId}:${clientSecret}`).toString('base64');

  const tokenRes = await fetch('https://zoom.us/oauth/token', {
    method: 'POST',
    headers: {
      'Authorization': `Basic ${credentials}`,
      'Content-Type': 'application/x-www-form-urlencoded'
    },
    body: `grant_type=account_credentials&account_id=${accountId}`
  });

  const tokenData = await tokenRes.json();
  const baseUrl = tokenData.api_url
    ? `${tokenData.api_url}/v2`
    : 'https://api.zoom.us/v2';

  return {
    accessToken: tokenData.access_token,
    baseUrl,
    async request(method, path, body = null) {
      const res = await fetch(`${this.baseUrl}${path}`, {
        method,
        headers: {
          'Authorization': `Bearer ${this.accessToken}`,
          'Content-Type': 'application/json'
        },
        body: body ? JSON.stringify(body) : undefined
      });
      if (!res.ok) {
        const err = await res.json();
        throw new Error(`Zoom API ${res.status}: ${err.message}`);
      }
      return res.json();
    }
  };
}
```
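
The client above falls back to the global URL when `api_url` is missing. If your app has a data residency requirement, you may prefer to fail instead. A minimal sketch of that check, where `resolve_base_url` and `required_host` are hypothetical names, not part of any Zoom SDK:

```python
from urllib.parse import urlparse

GLOBAL_API_URL = 'https://api.zoom.us'


def resolve_base_url(token_data, required_host=None):
    """Hypothetical helper: return the /v2 base URL for a parsed token response."""
    # Fall back to the global URL when the token has no api_url
    api_url = (token_data.get('api_url') or GLOBAL_API_URL).rstrip('/')
    host = urlparse(api_url).hostname
    # Refuse to continue if a specific regional host is required but not returned
    if required_host and host != required_host:
        raise ValueError(f'Expected {required_host}, got {host}')
    return f'{api_url}/v2'


token_data = {'access_token': 'eyJ...', 'api_url': 'https://api-eu.zoom.us'}
base_url = resolve_base_url(token_data, required_host='api-eu.zoom.us')
# base_url == 'https://api-eu.zoom.us/v2'
```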

## The `me` Keyword

The `me` keyword substitutes for `userId` or `accountId` in API paths. Its behavior varies by app type:

| App Type | `me` Behavior | When to Use |
|----------|---------------|-------------|
| **User-level OAuth** | Resolves to the authenticated user | **MUST use**: providing a `userId` causes an invalid token error |
| **Server-to-Server OAuth** | Not supported | **MUST NOT use**: provide the actual `userId` or email |
| **Account-level OAuth** | Resolves to the user who installed the app | Can use either `me` or `userId` |

### Examples

```bash
# User OAuth app — MUST use me
GET /v2/users/me
GET /v2/users/me/meetings

# S2S OAuth app — MUST use actual userId or email
GET /v2/users/abc123def
GET /v2/users/john@example.com
GET /v2/users/john@example.com/meetings
```
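
Code shared across app types can enforce the table's rules in one place. A minimal sketch, where `user_segment` and the app type labels (`user_oauth`, `s2s_oauth`, `account_oauth`) are hypothetical names:

```python
from urllib.parse import quote


def user_segment(app_type, user_id=None):
    """Hypothetical helper: return the {userId} path segment for an app type."""
    if app_type == 'user_oauth':
        # User-level tokens must always use `me`, so user_id is ignored
        return 'me'
    if app_type == 's2s_oauth':
        # S2S tokens need a real userId or email
        if not user_id or user_id == 'me':
            raise ValueError('S2S OAuth requires a userId or email')
        return quote(user_id, safe='@')
    if app_type == 'account_oauth':
        # Either form is allowed; default to the installing user
        return quote(user_id, safe='@') if user_id else 'me'
    raise ValueError(f'Unknown app type: {app_type}')


path = f"/users/{user_segment('s2s_oauth', 'john@example.com')}/meetings"
# path == '/users/john@example.com/meetings'
```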

### Common Error

Passing a `userId` with a user-level OAuth token returns:

```json
{
  "code": 4700,
  "message": "Invalid access token, does not contain scopes."
}
```

**Fix:** Replace the `userId` with `me`.

## Meeting ID vs UUID

- **Meeting ID**: Numeric identifier for the meeting. Reusable for recurring meetings. Expires 30 days after last use.
- **UUID**: Unique identifier for a specific meeting *instance*. Never expires. Generated per occurrence of recurring meetings.

### When to Use Which

| Use Case | Use |
|----------|-----|
| Get a scheduled meeting | Meeting ID |
| Get a past meeting instance | UUID |
| Get recordings for a specific session | UUID |
| Report on a specific occurrence | UUID |

### Double-Encoding UUIDs

UUIDs that begin with `/` or contain `//` **must be double URL-encoded**:

```javascript
function encodeUUID(uuid) {
  // Check if double-encoding is needed
  if (uuid.startsWith('/') || uuid.includes('//')) {
    return encodeURIComponent(encodeURIComponent(uuid));
  }
  return encodeURIComponent(uuid);
}

// UUID: /abcABC123==
// Single encode: %2FabcABC123%3D%3D
// Double encode: %252FabcABC123%253D%253D  ← Required

const meetingUUID = '/abcABC123==';
const url = `https://api.zoom.us/v2/past_meetings/${encodeUUID(meetingUUID)}`;
```

### Python

```python
from urllib.parse import quote

def encode_uuid(uuid_str):
    if uuid_str.startswith('/') or '//' in uuid_str:
        return quote(quote(uuid_str, safe=''), safe='')
    return quote(uuid_str, safe='')

uuid = '/abcABC123=='
url = f'https://api.zoom.us/v2/past_meetings/{encode_uuid(uuid)}'
```
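
The "When to Use Which" table and the encoding rule can be combined into one path builder. This is a sketch: `meeting_path` and the use case keys are hypothetical, and every path other than `/past_meetings/` is an assumption to confirm in the API reference.

```python
from urllib.parse import quote

# Assumed paths (except /past_meetings/); verify against the API reference
UUID_PATHS = {
    'past_instance': '/past_meetings/{}',
    'recordings': '/meetings/{}/recordings',
    'report': '/report/meetings/{}',
}


def encode_uuid(uuid_str):
    once = quote(uuid_str, safe='')
    needs_double = uuid_str.startswith('/') or '//' in uuid_str
    return quote(once, safe='') if needs_double else once


def meeting_path(use_case, identifier):
    """Hypothetical helper: pass a meeting ID for 'scheduled', a UUID otherwise."""
    if use_case == 'scheduled':
        # Numeric meeting IDs need no encoding
        return f'/meetings/{int(identifier)}'
    return UUID_PATHS[use_case].format(encode_uuid(identifier))


path = meeting_path('recordings', '/abcABC123==')
# path == '/meetings/%252FabcABC123%253D%253D/recordings'
```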

## Time Formats

Zoom API uses ISO 8601 with two variants:

| Format | Meaning | Example |
|--------|---------|---------|
| `yyyy-MM-ddTHH:mm:ssZ` | **UTC time** (Z suffix) | `2025-03-15T10:00:00Z` |
| `yyyy-MM-ddTHH:mm:ss` | **Local time** (no Z, uses `timezone` field) | `2025-03-15T10:00:00` |

### Setting Meeting Time

```json
{
  "topic": "Team Meeting",
  "type": 2,
  "start_time": "2025-03-15T10:00:00",
  "timezone": "America/Los_Angeles",
  "duration": 60
}
```

Or using UTC directly:

```json
{
  "topic": "Team Meeting",
  "type": 2,
  "start_time": "2025-03-15T17:00:00Z",
  "duration": 60
}
```

**Note:** Some Report APIs only accept UTC format. Always check the endpoint reference for the accepted format.
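
One way to avoid mixing the two variants is to let the datetime value pick the format. A minimal sketch, where `start_time_fields` is a hypothetical helper and the fixed UTC-7 offset stands in for Los Angeles daylight time on the example date:

```python
from datetime import datetime, timedelta, timezone


def start_time_fields(dt, tz_name=None):
    """Hypothetical helper: build start_time (and timezone) request fields."""
    if dt.tzinfo is not None:
        # Aware datetime: convert to UTC and append the Z suffix
        utc = dt.astimezone(timezone.utc)
        return {'start_time': utc.strftime('%Y-%m-%dT%H:%M:%SZ')}
    if tz_name is None:
        raise ValueError('Local times need a timezone name')
    # Naive datetime: send local time with no Z, plus the timezone field
    return {'start_time': dt.strftime('%Y-%m-%dT%H:%M:%S'), 'timezone': tz_name}


pdt = timezone(timedelta(hours=-7))  # assumed offset for 2025-03-15 in Los Angeles
utc_fields = start_time_fields(datetime(2025, 3, 15, 10, tzinfo=pdt))
# utc_fields == {'start_time': '2025-03-15T17:00:00Z'}
local_fields = start_time_fields(datetime(2025, 3, 15, 10), 'America/Los_Angeles')
```

Both calls describe the same instant and match the two JSON bodies above.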

### Date-Only Parameters

Some endpoints (e.g., recordings list) use `YYYY-MM-DD` format:

```bash
GET /v2/users/me/recordings?from=2025-01-01&to=2025-01-31
```
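
To cover a longer period, you can split it into several `from`/`to` windows. A minimal sketch, assuming one calendar month per request is an acceptable window (check the endpoint reference for the actual limit); `monthly_queries` is a hypothetical helper:

```python
import calendar
from datetime import date, timedelta
from urllib.parse import urlencode


def monthly_queries(start, end):
    """Hypothetical helper: yield from/to query strings, one per calendar month."""
    current = start
    while current <= end:
        # Assumption: a window ends at the end of the month (or at `end`)
        last_day = calendar.monthrange(current.year, current.month)[1]
        window_end = min(current.replace(day=last_day), end)
        # date.isoformat() produces YYYY-MM-DD
        yield urlencode({'from': current.isoformat(), 'to': window_end.isoformat()})
        current = window_end + timedelta(days=1)


queries = list(monthly_queries(date(2025, 1, 1), date(2025, 2, 15)))
# ['from=2025-01-01&to=2025-01-31', 'from=2025-02-01&to=2025-02-15']
```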

## Download URLs

Recording `download_url` values in API responses and webhook payloads are dynamically generated and require authentication.

### Authentication Methods

1. **Bearer token in Authorization header** (recommended):
```bash
curl -L -H "Authorization: Bearer ACCESS_TOKEN" \
  "https://zoom.us/rec/archive/download/xyz"
```

2. **`download_access_token`** from webhook payload (for webhook-triggered downloads):
```bash
curl -L -H "Authorization: Bearer DOWNLOAD_ACCESS_TOKEN" \
  "https://zoom.us/rec/archive/download/xyz"
```

### Follow Redirects

Download URLs may return HTTP 301/302 redirects. Always follow them:

```javascript
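// Node.js: fetch follows redirects by default (set explicitly here)
const response = await fetch(downloadUrl, {
  headers: { 'Authorization': `Bearer ${accessToken}` },
  redirect: 'follow'
});
if (!response.ok) {
  // Avoid treating an error body as the recording
  throw new Error(`Download failed: ${response.status}`);
}

const fileBuffer = await response.arrayBuffer();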
```

```python
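# Python: requests follows redirects on GET by default (set explicitly here)
import requests

response = requests.get(
    download_url,
    headers={'Authorization': f'Bearer {access_token}'},
    allow_redirects=True,
    stream=True
)
response.raise_for_status()  # Avoid saving an error body as the recording

# Stream to disk in chunks instead of loading the whole file into memory
with open('recording.mp4', 'wb') as f:
    for chunk in response.iter_content(chunk_size=8192):
        f.write(chunk)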
```

## Personal Meeting ID (PMI)

Users can create meetings with their PMI. The API returns a unique meeting ID in the response, but webhook events still reference the PMI. Use the PMI when passing IDs to API endpoints for PMI-based meetings.
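
A minimal sketch of picking the right ID after creating a meeting. `api_meeting_id` is a hypothetical helper, the IDs are made up, and the caller passes in the user's PMI:

```python
def api_meeting_id(request_body, meeting, pmi):
    """Hypothetical helper: return the ID to use in later calls and webhook matching."""
    # settings.use_pmi comes from the create-meeting request
    uses_pmi = request_body.get('settings', {}).get('use_pmi', False)
    if uses_pmi and pmi:
        return str(pmi)
    return str(meeting['id'])


request_body = {'topic': 'My Personal Room', 'settings': {'use_pmi': True}}
created = {'id': 11111111111}
meeting_id = api_meeting_id(request_body, created, '2222222222')
# meeting_id == '2222222222'
```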

## Shared Access Permissions

Users with Schedule Privilege or role-based access can act on behalf of other users. If your app accesses resources of a user other than the one who installed the app, that user must have authorized shared access permissions.

**Error when shared access is not granted:**

```json
{
  "code": 403,
  "message": "authenticated user has not permitted access to the targeted resource"
}
```

**Resolution:** Direct the user to enable shared access permissions in their Zoom settings. See the [Zoom Help Center](https://support.zoom.us/hc/en-us/articles/4413265586189) for user-facing instructions.
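
Because this error needs user action, it helps to tell it apart from other failures. A minimal sketch, assuming the error body keeps the `code` and `message` shown above; `is_shared_access_error` is a hypothetical helper:

```python
import json

# Assumption: the message text stays stable across responses
SHARED_ACCESS_TEXT = 'has not permitted access to the targeted resource'


def is_shared_access_error(body_text):
    """Hypothetical helper: True if the raw error body is the shared access error."""
    try:
        body = json.loads(body_text)
    except ValueError:
        return False  # Not JSON, so not this error
    if not isinstance(body, dict):
        return False
    message = str(body.get('message', '')).lower()
    return body.get('code') == 403 and SHARED_ACCESS_TEXT in message
```

When it returns `True`, show the user the help link instead of retrying the request.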

## Email Address Display Rules

External participant emails are shown only if at least one of the following is true:

- The participant entered their email during registration
- The host provided the email via calendar integration, authentication exception, or breakout room assignment
- A CSV was imported for webinar panelists/attendees

## High API Failure Rates

If your app has a consistently high error-to-request ratio, Zoom may disable it. Handle error responses explicitly, retry transient failures with a delay between attempts, and do not repeat requests that cannot succeed unchanged.
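
One common retry approach is exponential backoff with full jitter. A minimal sketch, where `send_with_retry` is a hypothetical helper and the retryable status codes, attempt count, and base delay are assumptions to tune for your app:

```python
import random
import time

# Assumption: only rate limiting and server errors are worth retrying
RETRYABLE_STATUS = {429, 500, 502, 503, 504}


def send_with_retry(send, max_attempts=4, base_delay=1.0, sleep=time.sleep):
    """Hypothetical helper: call send() until success, a permanent error, or the limit.

    send() must return an object with a status_code attribute.
    """
    for attempt in range(max_attempts):
        response = send()
        is_last = attempt == max_attempts - 1
        if response.status_code not in RETRYABLE_STATUS or is_last:
            return response
        # Full jitter: wait a random time up to base_delay * 2^attempt seconds
        sleep(random.uniform(0, base_delay * 2 ** attempt))
```

Wrap a call as `send_with_retry(lambda: requests.get(url, headers=headers))`. Statuses such as 400, 401, and 403 return immediately, so a bad request adds one failure rather than several.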

## Request Authentication

All API requests require a Bearer token in the `Authorization` header:

```
Authorization: Bearer {access_token}
```
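
A minimal sketch of attaching the header with the standard library; `build_request` is a hypothetical helper and `ACCESS_TOKEN` is a placeholder:

```python
from urllib.request import Request


def build_request(base_url, path, access_token):
    """Hypothetical helper: build (but do not send) an authenticated GET request."""
    return Request(
        f'{base_url}{path}',
        headers={'Authorization': f'Bearer {access_token}'},
    )


request = build_request('https://api.zoom.us/v2', '/users/me', 'ACCESS_TOKEN')
# Send it with urllib.request.urlopen(request)
```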

> **Full auth implementation:** See [Authentication Flows](authentication-flows.md) or the **[zoom-oauth](../../oauth/SKILL.md)** skill.

## Resources

- **Using Zoom APIs**: https://developers.zoom.us/docs/api/using-zoom-apis/
- **API Reference**: https://developers.zoom.us/docs/api/rest/reference/zoom-api/methods/
