# Authentication Flows

All Zoom REST API requests require OAuth 2.0 authentication. This guide covers all supported OAuth flows and when to use each.

> **Complete OAuth implementation guide:** See the **[zoom-oauth](../../oauth/SKILL.md)** skill for full code examples, token storage, and production patterns.

## Flow Selection

| Flow | Use Case | User Interaction | Token Lifetime |
|------|----------|------------------|----------------|
| **Server-to-Server OAuth** | Backend automation, bots, integrations | None | 1 hour |
| **Authorization Code** | User-facing web apps | User consent flow | 1 hour (refresh: 15 years) |
| **Authorization Code + PKCE** | SPAs, mobile apps | User consent flow | 1 hour (refresh: 15 years) |
| **Device Code** | TV/IoT devices, CLI tools | User enters code on separate device | 1 hour (refresh: 15 years) |
| ~~**JWT**~~ | ~~Legacy~~ | ~~None~~ | **DEPRECATED** — migrate to S2S OAuth |
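
The table reduces to three questions about the app. A minimal sketch of that decision, where `chooseFlow` and its three flags are hypothetical names used only for illustration:

```javascript
// Hypothetical helper: maps app traits to a row of the Flow Selection table.
function chooseFlow({ actsForUser, hasBrowser, canKeepSecret }) {
  // No user consent needed: account-level credentials are enough
  if (!actsForUser) return 'Server-to-Server OAuth';
  // TVs, IoT devices, and CLIs hand consent off to a second device
  if (!hasBrowser) return 'Device Code';
  // SPAs and mobile apps cannot hide a client secret, so they add PKCE
  return canKeepSecret ? 'Authorization Code' : 'Authorization Code + PKCE';
}
```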

## Server-to-Server OAuth (Recommended for Backend)

No user interaction required. Best for automation, scheduled tasks, and backend services.

### Setup

1. Go to [Zoom App Marketplace](https://marketplace.zoom.us/) → **Develop** → **Build App**
2. Select **Server-to-Server OAuth**
3. Note: **Account ID**, **Client ID**, **Client Secret**
4. Add required scopes (e.g., `meeting:write:admin`, `user:read:admin`)

### Get Access Token

```bash
curl -X POST "https://zoom.us/oauth/token" \
  -H "Authorization: Basic $(echo -n 'CLIENT_ID:CLIENT_SECRET' | base64)" \
  -H "Content-Type: application/x-www-form-urlencoded" \
  -d "grant_type=account_credentials&account_id=ACCOUNT_ID"
```

### Response

```json
{
  "access_token": "eyJhbGciOiJIUzI1NiJ9...",
  "token_type": "bearer",
  "expires_in": 3600,
  "scope": "meeting:read meeting:write user:read",
  "api_url": "https://api.zoom.us"
}
```

### Node.js — Token Manager with Auto-Refresh

```javascript
class ZoomS2SAuth {
  constructor(accountId, clientId, clientSecret) {
    this.accountId = accountId;
    this.clientId = clientId;
    this.clientSecret = clientSecret;
    this.token = null;
    this.tokenExpiry = 0;
  }

  async getAccessToken() {
    // Return cached token if valid (with 60s buffer)
    if (this.token && Date.now() < this.tokenExpiry - 60000) {
      return this.token;
    }

    const credentials = Buffer.from(
      `${this.clientId}:${this.clientSecret}`
    ).toString('base64');

    const response = await fetch('https://zoom.us/oauth/token', {
      method: 'POST',
      headers: {
        'Authorization': `Basic ${credentials}`,
        'Content-Type': 'application/x-www-form-urlencoded'
      },
      body: `grant_type=account_credentials&account_id=${this.accountId}`
    });

    if (!response.ok) {
      const err = await response.json();
      throw new Error(`Token error: ${err.error} - ${err.reason}`);
    }

    const data = await response.json();
    this.token = data.access_token;
    this.tokenExpiry = Date.now() + (data.expires_in * 1000);

    return this.token;
  }

  async request(method, path, body = null) {
    const token = await this.getAccessToken();

    const response = await fetch(`https://api.zoom.us/v2${path}`, {
      method,
      headers: {
        'Authorization': `Bearer ${token}`,
        'Content-Type': 'application/json'
      },
      body: body ? JSON.stringify(body) : undefined
    });

    if (!response.ok) {
      const err = await response.json().catch(() => ({}));
      throw new Error(`Zoom API ${response.status}: ${JSON.stringify(err)}`);
    }

    // Some endpoints return 204 No Content
    if (response.status === 204) return null;
    return response.json();
  }
}

// Usage (needs Node.js 18+ for built-in fetch and an ES module for top-level await)
const zoom = new ZoomS2SAuth(
  process.env.ZOOM_ACCOUNT_ID,
  process.env.ZOOM_CLIENT_ID,
  process.env.ZOOM_CLIENT_SECRET
);

const users = await zoom.request('GET', '/users?page_size=300');
const meeting = await zoom.request('POST', '/users/user@example.com/meetings', {
  topic: 'API Meeting', type: 2, duration: 30
});
```

### Python — Token Manager

```python
import requests
import time
from base64 import b64encode

class ZoomS2SAuth:
    def __init__(self, account_id, client_id, client_secret):
        self.account_id = account_id
        self.client_id = client_id
        self.client_secret = client_secret
        self.token = None
        self.token_expiry = 0

    def get_access_token(self):
        # Return cached token if valid (with 60s buffer)
        if self.token and time.time() < self.token_expiry - 60:
            return self.token

        credentials = b64encode(
            f'{self.client_id}:{self.client_secret}'.encode()
        ).decode()

        response = requests.post(
            'https://zoom.us/oauth/token',
            headers={
                'Authorization': f'Basic {credentials}',
                'Content-Type': 'application/x-www-form-urlencoded'
            },
            data=f'grant_type=account_credentials&account_id={self.account_id}'
        )
        response.raise_for_status()

        data = response.json()
        self.token = data['access_token']
        self.token_expiry = time.time() + data['expires_in']
        return self.token

    def request(self, method, path, json_data=None):
        token = self.get_access_token()
        response = requests.request(
            method,
            f'https://api.zoom.us/v2{path}',
            headers={'Authorization': f'Bearer {token}'},
            json=json_data,
            timeout=30
        )
        response.raise_for_status()
        # Some endpoints return 204 No Content
        return response.json() if response.content else None
```

## User OAuth (Authorization Code)

For apps that act on behalf of individual Zoom users.

### Flow

```
1. User clicks "Connect to Zoom"
2. Redirect to: https://zoom.us/oauth/authorize?response_type=code&client_id=XXX&redirect_uri=YYY&state=ZZZ
3. User grants permission
4. Zoom redirects to callback: https://yourapp.com/callback?code=AUTH_CODE&state=ZZZ
5. Verify that state matches the value sent in step 2, then exchange code for tokens
6. Use access_token for API calls
7. Refresh the access token when it expires
```
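
The redirect and callback steps can be sketched as follows. The URL and query parameters come from the flow above; `buildAuthorizeUrl`, `readCallback`, and the `session` object (any per-user server-side store) are hypothetical.

```javascript
const { randomBytes } = require('node:crypto');

// Hypothetical helper: builds the consent URL and remembers a random state value
function buildAuthorizeUrl(clientId, redirectUri, session) {
  session.oauthState = randomBytes(16).toString('hex');
  const url = new URL('https://zoom.us/oauth/authorize');
  url.search = new URLSearchParams({
    response_type: 'code',
    client_id: clientId,
    redirect_uri: redirectUri,
    state: session.oauthState
  }).toString();
  return url.toString();
}

// Hypothetical helper: checks state and returns the authorization code
function readCallback(callbackUrl, session) {
  const params = new URL(callbackUrl).searchParams;
  const expected = session.oauthState;
  delete session.oauthState; // Each state value is accepted at most once

  if (!expected || params.get('state') !== expected) {
    throw new Error('State mismatch');
  }
  const code = params.get('code');
  if (!code) {
    throw new Error(`Authorization failed: ${params.get('error') ?? 'no code returned'}`);
  }
  return code;
}
```

The `state` check rejects callbacks that this user's session did not start, which is what protects the flow against CSRF.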

### Exchange Code for Token

```bash
curl -X POST "https://zoom.us/oauth/token" \
  -H "Authorization: Basic $(echo -n 'CLIENT_ID:CLIENT_SECRET' | base64)" \
  -H "Content-Type: application/x-www-form-urlencoded" \
  -d "grant_type=authorization_code&code=AUTH_CODE&redirect_uri=https://yourapp.com/callback"
```
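
The PKCE variant adds a verifier and challenge pair to this exchange. A minimal sketch, assuming the standard RFC 7636 parameter names (`code_challenge`, `code_challenge_method`, `code_verifier`) and the `S256` method; the helper names are hypothetical, and client authentication at the token endpoint is left out because it depends on the app configuration.

```javascript
const { randomBytes, createHash } = require('node:crypto');

// S256 challenge per RFC 7636: base64url(SHA-256(verifier)), no padding
function challengeFor(verifier) {
  return createHash('sha256').update(verifier).digest('base64url');
}

// Hypothetical helper: 32 random bytes encode to a 43-character verifier
function createPkcePair() {
  const verifier = randomBytes(32).toString('base64url');
  return { verifier, challenge: challengeFor(verifier) };
}

// Hypothetical helper: form body for the token request, including the verifier
function pkceTokenBody(code, redirectUri, verifier) {
  return new URLSearchParams({
    grant_type: 'authorization_code',
    code,
    redirect_uri: redirectUri,
    code_verifier: verifier // Assumed RFC 7636 parameter name
  }).toString();
}
```

Send `code_challenge` and `code_challenge_method=S256` on the authorize URL, and keep the verifier on the client until the exchange. In a browser, the Web Crypto API would take the place of `node:crypto`.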

### Refresh Token

Each refresh returns a new refresh token. Store it and use it for the next refresh request.

```bash
curl -X POST "https://zoom.us/oauth/token" \
  -H "Authorization: Basic $(echo -n 'CLIENT_ID:CLIENT_SECRET' | base64)" \
  -H "Content-Type: application/x-www-form-urlencoded" \
  -d "grant_type=refresh_token&refresh_token=REFRESH_TOKEN"
```
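
A minimal Node.js sketch of the same request that also persists the `refresh_token` returned in the response. The `refreshTokens` function, the `store` object with `load`/`save` methods, and the injectable `fetchFn` parameter are assumptions.

```javascript
// Hypothetical helper: store is any object with async load() and save(tokens)
async function refreshTokens(store, clientId, clientSecret, fetchFn = fetch) {
  const { refreshToken } = await store.load();
  const credentials = Buffer.from(`${clientId}:${clientSecret}`).toString('base64');

  const response = await fetchFn('https://zoom.us/oauth/token', {
    method: 'POST',
    headers: {
      'Authorization': `Basic ${credentials}`,
      'Content-Type': 'application/x-www-form-urlencoded'
    },
    body: new URLSearchParams({
      grant_type: 'refresh_token',
      refresh_token: refreshToken
    }).toString()
  });

  const data = await response.json().catch(() => ({}));
  if (!response.ok) {
    // Expose the OAuth error code (e.g. invalid_grant) to the caller
    const error = new Error(`Refresh failed: ${data.error}`);
    error.code = data.error;
    throw error;
  }

  // Save both tokens before returning so the new refresh token is not lost
  await store.save({
    accessToken: data.access_token,
    refreshToken: data.refresh_token,
    expiresAt: Date.now() + data.expires_in * 1000
  });
  return data.access_token;
}
```

If several processes share one user's tokens, serialize refreshes (for example, with a database lock) so two workers do not submit the same refresh token.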

### Important: `me` Keyword

User OAuth apps **must** use `me` instead of `userId` in API paths:

```bash
# CORRECT for user OAuth
GET /v2/users/me/meetings

# WRONG for user OAuth — will return "Invalid access token"
GET /v2/users/abc123/meetings
```
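
Code shared between user-level and Server-to-Server apps can keep this rule in one place. A small sketch, where `userPath` and the `'user'`/`'s2s'` labels are hypothetical:

```javascript
// Hypothetical helper: builds /users/{me|userId}/{resource} for the given app level
function userPath(appLevel, resource, userId) {
  if (appLevel === 'user') {
    // User-level OAuth apps must use `me` instead of userId
    if (userId) throw new Error('User-level apps must not pass a userId');
    return `/users/me/${resource}`;
  }
  if (!userId) throw new Error('userId is required for Server-to-Server calls');
  return `/users/${encodeURIComponent(userId)}/${resource}`;
}
```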

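## Common Scopes

The table lists classic scope names. Apps that use granular scopes have more specific names (e.g., `meeting:write:meeting:admin`); check the Scopes Reference under Resources for the names that apply to your app.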

| Scope | Description |
|-------|-------------|
| `user:read` | Read user profile |
| `user:read:admin` | Read all users (admin) |
| `user:write:admin` | Manage all users (admin) |
| `meeting:read` | Read meeting data |
| `meeting:write` | Create/update meetings |
| `meeting:write:admin` | Create/update any user's meetings |
| `recording:read` | Access recordings |
| `recording:write` | Manage recordings |
| `webinar:read` | Read webinar data |
| `webinar:write` | Manage webinars |
| `report:read:admin` | View reports |

**Best practice:** Request only the scopes you need. Fewer scopes mean less friction on the consent screen and faster app approval.
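
The token response reports granted scopes as a space-separated `scope` string, so an app can check them before calling an endpoint. A minimal sketch with a hypothetical `missingScopes` helper; it compares names exactly and assumes no scope implies another.

```javascript
// Hypothetical helper: returns the required scopes absent from the token response
function missingScopes(tokenResponse, required) {
  const granted = new Set((tokenResponse.scope ?? '').split(' ').filter(Boolean));
  return required.filter((scope) => !granted.has(scope));
}

const missing = missingScopes(
  { scope: 'meeting:read meeting:write user:read' },
  ['meeting:write', 'recording:read']
);
// missing is ['recording:read']
```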

## Token Storage Best Practices

```javascript
// DO: Encrypt tokens at rest
const encrypted = encrypt(accessToken, process.env.ENCRYPTION_KEY);
await db.tokens.upsert({ userId, encrypted, expiresAt });

// DO: Use httpOnly secure cookies for web apps
res.cookie('zoom_session', sessionId, {
  httpOnly: true, secure: true, sameSite: 'strict', maxAge: 3600000
});

// DON'T: Store tokens in localStorage or log them
localStorage.setItem('zoom_token', token);  // INSECURE
console.log('Token:', accessToken);          // LEAKS CREDENTIALS
```
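
One way to fill in `encrypt` is AES-256-GCM from Node's built-in `crypto` module. This is a sketch under two assumptions: `ENCRYPTION_KEY` holds 32 random bytes encoded as base64, and the IV, auth tag, and ciphertext are stored together in one string. The matching `decrypt` helper is also hypothetical.

```javascript
const { createCipheriv, createDecipheriv, randomBytes } = require('node:crypto');

// Assumed layout: base64(12-byte IV | 16-byte auth tag | ciphertext)
function encrypt(plaintext, keyBase64) {
  const key = Buffer.from(keyBase64, 'base64'); // Must decode to 32 bytes
  const iv = randomBytes(12); // Fresh IV for every encryption
  const cipher = createCipheriv('aes-256-gcm', key, iv);
  const ciphertext = Buffer.concat([cipher.update(plaintext, 'utf8'), cipher.final()]);
  return Buffer.concat([iv, cipher.getAuthTag(), ciphertext]).toString('base64');
}

// Hypothetical counterpart: throws if the payload was altered or the key is wrong
function decrypt(payload, keyBase64) {
  const key = Buffer.from(keyBase64, 'base64');
  const raw = Buffer.from(payload, 'base64');
  const decipher = createDecipheriv('aes-256-gcm', key, raw.subarray(0, 12));
  decipher.setAuthTag(raw.subarray(12, 28));
  return Buffer.concat([decipher.update(raw.subarray(28)), decipher.final()]).toString('utf8');
}
```

A suitable key can be generated with `openssl rand -base64 32`. GCM authenticates the ciphertext, so a tampered database row fails to decrypt instead of yielding a corrupted token.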

## Error Handling

| Error | Cause | Solution |
|-------|-------|----------|
| `invalid_grant` | Expired/used auth code or refresh token | Restart OAuth flow or re-authenticate |
| `invalid_client` | Wrong client ID or secret | Verify credentials |
| `invalid_scope` | Scope not approved for your app | Check app scopes in Marketplace |
| `access_denied` | User denied permission | Handle gracefully in UI |

```javascript
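// refreshAccessToken and redirectToOAuthFlow are placeholders for your own code.
// error.response.data assumes an axios-style error object.
try {
  const token = await refreshAccessToken(refreshToken);
} catch (error) {
  if (error.response?.data?.error === 'invalid_grant') {
    // Refresh token revoked or expired: re-authenticate
    redirectToOAuthFlow();
  } else {
    // Do not swallow network failures or other OAuth errors
    throw error;
  }
}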
```
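
The remaining rows of the table can be routed the same way. A minimal sketch, where `actionForOAuthError` and the returned action labels are hypothetical names for the app's own handlers:

```javascript
// Hypothetical helper: maps an OAuth error code to the app's next step
function actionForOAuthError(errorCode) {
  switch (errorCode) {
    case 'invalid_grant':
      return 'reauthenticate'; // The user must go through consent again
    case 'invalid_client':
    case 'invalid_scope':
      return 'fix_app_config'; // Retrying will not help until settings change
    case 'access_denied':
      return 'show_denied_message'; // The user declined; explain and offer a retry
    default:
      return 'rethrow'; // Unknown errors should surface to the caller
  }
}
```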

## Migration from JWT (Deprecated)

The JWT app type on Zoom Marketplace is deprecated. This does **not** affect JWTs used elsewhere (e.g., Video SDK signatures).

**Steps:**
1. Create a Server-to-Server OAuth app
2. Request the same scopes
3. Replace JWT token generation with OAuth token endpoint
4. Test all endpoints
5. Delete the JWT app
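
Step 4 can be partly automated for read-only endpoints. A minimal sketch, assuming a client with the `request(method, path)` shape of `ZoomS2SAuth` above; `smokeTest` is a hypothetical helper and the path list should come from your own integration.

```javascript
// Hypothetical helper: GETs each path and collects failures instead of stopping early
async function smokeTest(client, paths) {
  const failures = [];
  for (const path of paths) {
    try {
      await client.request('GET', path); // Sequential calls keep request volume low
    } catch (error) {
      failures.push({ path, message: error.message });
    }
  }
  return failures;
}

// Usage: const failures = await smokeTest(zoom, ['/users?page_size=1']);
```

Failures at this stage often point to a scope the new app is missing. Write endpoints are safer to test by hand against a test user.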

## Resources

- **OAuth Guide**: https://developers.zoom.us/docs/integrations/oauth/
- **S2S OAuth**: https://developers.zoom.us/docs/internal-apps/s2s-oauth/
- **Scopes Reference**: https://developers.zoom.us/docs/integrations/oauth-scopes/
- **Full OAuth Skill**: See **[zoom-oauth](../../oauth/SKILL.md)**
