---
title: "Meeting URLs vs Meeting SDK Joining"
---

# Meeting URLs vs Meeting SDK Joining

Forum questions often conflate meeting URLs with SDK joining:

- “How do I generate a Zoom meeting URL server-side?”
- “How do I join a meeting via API?”
- “Can I use `join_url` with Meeting SDK?”

## REST API: What You Get

When you create a meeting via the REST API, the response typically includes:

- `join_url`: the link participants open to join from a Zoom client or the browser
- `start_url`: the link the host opens to start the meeting (often time-limited and tied to the host's identity, so do not share it with participants)
- `id`: the numeric meeting ID, also called the meeting number
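
A minimal sketch of getting these URLs server-side and keeping `start_url` away from participants. The endpoint path, the `topic` request field, and Bearer-token auth are assumptions to check against the current API reference. The helper names and sample values are hypothetical.

```python
import json
import urllib.parse
import urllib.request

# Assumption: base URL and path of the create-meeting endpoint.
API_BASE = "https://api.zoom.us/v2"


def build_create_request(token: str, user_id: str, topic: str) -> urllib.request.Request:
    """Hypothetical helper: build (but do not send) the create-meeting request."""
    url = f"{API_BASE}/users/{urllib.parse.quote(user_id, safe='')}/meetings"
    return urllib.request.Request(
        url,
        data=json.dumps({"topic": topic}).encode("utf-8"),  # assumed request field
        headers={
            "Authorization": f"Bearer {token}",  # assumed OAuth access token
            "Content-Type": "application/json",
        },
        method="POST",
    )


def split_meeting_response(meeting: dict) -> tuple:
    """Hypothetical helper: return (participant_view, host_view)."""
    participant = {"id": meeting["id"], "join_url": meeting["join_url"]}
    # Only the host view carries start_url.
    host = {**participant, "start_url": meeting["start_url"]}
    return participant, host


# Placeholder response, not real API output.
sample = {
    "id": 12345678901,
    "join_url": "https://example.com/join",
    "start_url": "https://example.com/start",
}
participant_view, host_view = split_meeting_response(sample)
```

To make the call, pass the request to `urllib.request.urlopen` and parse the JSON body. The URLs come back in the response, so there is no need to assemble them by hand.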

## Meeting SDK: What It Uses

Meeting SDK integrations generally use:

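- `meetingNumber` (the numeric meeting `id` returned by the REST API)
- Meeting SDK **signature** (generated server-side so the signing secret never reaches the client)
- `role` (`0` to join as a participant, `1` to start as the host)
- passcode (if the meeting requires one)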

In short, you usually do **not** pass `join_url` to the Meeting SDK. You pass the meeting number and the SDK signature instead.
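
A small sketch of that mapping: the backend turns a create-meeting response into the values the client hands to the SDK, and `join_url` is never read. It assumes the REST response stores the passcode under `password`. The `signature` and `passcode` output keys and the helper name are hypothetical, since exact parameter names vary by SDK platform.

```python
def build_sdk_join_params(meeting: dict, signature: str, role: int = 0) -> dict:
    """Hypothetical helper: map a REST meeting object to SDK join inputs."""
    params = {
        "meetingNumber": str(meeting["id"]),  # from the REST id, not join_url
        "signature": signature,  # generated server-side; key name is hypothetical
        "role": role,  # 0 join, 1 start
    }
    # Assumption: the REST field is "password"; the output key is hypothetical.
    if meeting.get("password"):
        params["passcode"] = meeting["password"]
    return params


# Placeholder response, not real API output.
meeting = {
    "id": 12345678901,
    "join_url": "https://example.com/join",
    "password": "abc123",
}
join_params = build_sdk_join_params(meeting, signature="placeholder-signature")
```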

## “Join via API” Clarification

The REST API does not “join” a meeting as a client. To build an embedded or automated participant, you typically need one of the following, depending on the end goal:

- Meeting SDK (embed/join/start flows)
- bot-style patterns (Linux Meeting SDK, or RTMS for media access)

