# Rate Limiting Strategy

Zoom API rate limits by plan and endpoint category, plus strategies for handling them in production.

## Rate Limits by Account Plan

Rate limits are **per-account** (shared by all users and all apps on the account):

### Main REST API

| Category | Free | Pro | Business+ |
|----------|------|-----|-----------|
| **Light** | 4/sec, 6,000/day | 30/sec | 80/sec |
| **Medium** | 2/sec, 2,000/day | 20/sec | 60/sec |
| **Heavy** | 1/sec, 1,000/day | 10/sec* | 40/sec* |
| **Resource-Intensive** | 10/min, 30,000/day | 10/min* | 20/min* |

**\* Combined daily limits:**
- **Pro**: 30,000/day (Heavy + Resource-Intensive shared)
- **Business+**: 60,000/day (Heavy + Resource-Intensive shared)

**Business+** includes: Business, Education, Enterprise, and Partners.
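
A client can turn these limits into a minimum delay between requests. The following is a minimal sketch using the values from the table above; `MAIN_API_LIMITS`, `minSpacingMs`, and the `share` parameter are hypothetical names, and `share` assumes you reserve only part of the account quota because other apps draw from it too.

```javascript
// Hypothetical lookup table: [requests, windowMs], copied from the Main REST API table.
const MAIN_API_LIMITS = {
  free: {
    light: [4, 1000], medium: [2, 1000], heavy: [1, 1000], resourceIntensive: [10, 60000],
  },
  pro: {
    light: [30, 1000], medium: [20, 1000], heavy: [10, 1000], resourceIntensive: [10, 60000],
  },
  businessPlus: {
    light: [80, 1000], medium: [60, 1000], heavy: [40, 1000], resourceIntensive: [20, 60000],
  },
};

// Smallest gap (ms) between request starts that stays within this app's share.
// `share` is an assumed fraction (0 < share <= 1) of the account-wide limit.
function minSpacingMs(plan, category, share = 1) {
  const [requests, windowMs] = MAIN_API_LIMITS[plan][category];
  return Math.ceil(windowMs / (requests * share)); // Round up to stay under the limit
}

console.log(minSpacingMs('pro', 'heavy'));               // 100
console.log(minSpacingMs('businessPlus', 'light', 0.5)); // 25
```

Spacing alone does not protect the daily cap. At the full Heavy rate, a Pro account uses its 30,000 requests in 3,000 seconds (50 minutes), and a Business+ account uses its 60,000 in 1,500 seconds (25 minutes).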

### Zoom Phone API

| Category | Pro | Business+ |
|----------|-----|-----------|
| **Light** | 20/sec | 40/sec |
| **Medium** | 10/sec | 20/sec |
| **Heavy** | 5/sec, 15,000/day* | 10/sec, 30,000/day* |
| **Resource-Intensive** | 5/min, 15,000/day* | 10/min, 30,000/day* |

**\* Daily limit shared** between Heavy and Resource-Intensive.

### Zoom Contact Center API

| Category | Pro | Business+ |
|----------|-----|-----------|
| **Light** | 20/sec | 40/sec |
| **Medium** | 10/sec | 20/sec |
| **Heavy** | 5/sec, 15,000/day* | 10/sec, 30,000/day* |

**\* Daily limit shared** with Resource-Intensive APIs.

### Video SDK Account Rate Limits

| Plan | Rate Limit Tier |
|------|-----------------|
| Pay As You Go (Deprecated) | Pro |
| Annual Prepay Monthly Usage | Pro |
| All other plans | Business+ |

## Endpoint Category Examples

| Light | Medium | Heavy |
|-------|--------|-------|
| Get A Meeting | Create Meeting | Get Daily Usage Report |
| Get Meeting Recordings | List All Recordings | List Devices |
| Add Meeting Registrant | Get Past Meeting Participants | — |
| Update A Meeting | List Meetings | — |

## Per-User Daily Limits

These are separate from account-level rate limits:

| Operation | Limit | Reset |
|-----------|-------|-------|
| Meeting/Webinar Create/Update | **100/day per user** | 00:00 UTC |
| Registrant Addition | **3/day per registrant** | 00:00 UTC |
| Registrant Status Updates | **10/day per registrant** | 00:00 UTC |

**The 100/day limit** is shared across all Meeting/Webinar IDs hosted by a given user. To bulk-create meetings, distribute them across multiple host users.
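
One way to stay under this limit is to count creates and updates per host and clear the counts at 00:00 UTC. This is a minimal in-memory sketch; `HostDailyBudget` and `tryConsume` are hypothetical names, and it assumes this process is the only one spending each host's quota.

```javascript
// Hypothetical helper: tracks create/update calls per host for the current UTC day.
class HostDailyBudget {
  // `now` is injectable so the UTC rollover can be simulated.
  constructor(limit = 100, now = () => new Date()) {
    this.limit = limit;
    this.now = now;
    this.day = null;
    this.counts = new Map();
  }

  // Records one call and returns true, or returns false if the host is at its limit.
  tryConsume(hostId) {
    const today = this.now().toISOString().slice(0, 10); // YYYY-MM-DD in UTC
    if (today !== this.day) {
      this.day = today;
      this.counts.clear(); // New UTC day: every host starts from zero
    }
    const used = this.counts.get(hostId) ?? 0;
    if (used >= this.limit) return false;
    this.counts.set(hostId, used + 1);
    return true;
  }
}
```

Call `tryConsume(host)` before each create or update and pick another host when it returns `false`. With several workers, the counts would need to live in shared storage instead of a local `Map`.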

## Concurrent Request Limits (Lock-Key)

Zoom enforces single-concurrency on certain resource operations:

| Scenario | Behavior |
|----------|----------|
| Multiple DELETE on same userId | Only 1 concurrent DELETE allowed |
| POST to `/v2/users` | Blocks GET/PATCH/PUT/DELETE until complete |

**Error:**
```json
{
  "code": 429,
  "message": "Too many concurrent requests. A request to disassociate this user has already been made."
}
```
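
To avoid this error, run operations on the same user one at a time while letting different users proceed in parallel. A minimal sketch using a promise chain per key, assuming a single process; `serializeByKey` and `tails` are hypothetical names.

```javascript
// Hypothetical helper: last pending promise for each key (for example, a userId).
const tails = new Map();

// Runs `task` after all earlier tasks for the same key have settled.
function serializeByKey(key, task) {
  const previous = tails.get(key) ?? Promise.resolve();
  const result = previous.then(() => task());

  // The stored tail never rejects, so one failure does not block later tasks.
  const tail = result.catch(() => {});
  tails.set(key, tail);

  // Drop the entry once no newer task has been queued for this key.
  tail.then(() => {
    if (tails.get(key) === tail) tails.delete(key);
  });

  return result; // The caller still sees the task's value or error
}
```

Wrap each call with the user ID as the key, for example ``serializeByKey(userId, () => zoom.request('DELETE', `/users/${userId}`))``, where `zoom.request` stands for your API client.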

## Response Headers

Every API response includes rate limit information:

| Header | Description |
|--------|-------------|
| `X-RateLimit-Category` | `Light`, `Medium`, `Heavy`, or `Resource-intensive` |
| `X-RateLimit-Type` | `QPS` (per-second) or `Daily-limit` |
| `X-RateLimit-Limit` | Max requests in current window |
| `X-RateLimit-Remaining` | Requests remaining |
| `X-RateLimit-Reset` | Unix timestamp when per-second limit resets |
| `Retry-After` | ISO 8601 datetime when daily limit resets |

### Example — Normal Response

```
X-RateLimit-Category: Medium
X-RateLimit-Type: QPS
X-RateLimit-Limit: 60
X-RateLimit-Remaining: 55
```

### Example — Per-Second Rate Limited

```
HTTP/1.1 429 Too Many Requests
X-RateLimit-Category: Light
X-RateLimit-Type: QPS
X-RateLimit-Limit: 80
X-RateLimit-Remaining: 0
X-RateLimit-Reset: 1705312800
```

### Example — Daily Rate Limited

```
HTTP/1.1 429 Too Many Requests
X-RateLimit-Category: Heavy
X-RateLimit-Type: Daily-limit
X-RateLimit-Limit: 60000
X-RateLimit-Remaining: 0
Retry-After: 2025-01-20T00:00:00Z
```
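
The two reset headers use different formats (Unix seconds and an ISO 8601 datetime), so it can help to normalize them in one place. A minimal sketch, assuming the header formats shown above; `parseRateLimit` and its returned field names are hypothetical.

```javascript
// Hypothetical helper: accepts any object with get(name), such as response.headers.
function parseRateLimit(headers) {
  // Returns null for missing headers instead of NaN.
  const toInt = name => {
    const value = headers.get(name);
    return value == null ? null : Number.parseInt(value, 10);
  };

  const retryAfter = headers.get('Retry-After'); // ISO 8601 datetime (daily limit)
  const reset = toInt('X-RateLimit-Reset');      // Unix seconds (per-second limit)

  let resumeAt = null;
  if (retryAfter) {
    resumeAt = new Date(retryAfter);
  } else if (reset !== null) {
    resumeAt = new Date(reset * 1000); // Date expects milliseconds
  }

  return {
    category: headers.get('X-RateLimit-Category') ?? null,
    isDaily: headers.get('X-RateLimit-Type') === 'Daily-limit',
    limit: toInt('X-RateLimit-Limit'),
    remaining: toInt('X-RateLimit-Remaining'),
    resumeAt,
  };
}
```

Call it as `parseRateLimit(response.headers)`. For the normal response above, `resumeAt` is `null` because neither reset header is present.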

## Strategy 1: Exponential Backoff with Jitter

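The simplest way to handle 429 responses is to retry with a growing, randomized delay. On a daily limit this version waits for the reset (up to 24 hours), so it suits background jobs rather than interactive requests: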

```javascript
async function callZoomAPI(url, options, maxRetries = 5) {
  for (let attempt = 0; attempt < maxRetries; attempt++) {
    const response = await fetch(url, options);

    if (response.status === 429) {
      // Check for daily limit (Retry-After header)
      const retryAfter = response.headers.get('Retry-After');
      if (retryAfter) {
        const waitMs = new Date(retryAfter) - Date.now();
        console.warn(`Daily limit hit. Retry after: ${retryAfter}`);
        if (waitMs > 0 && waitMs < 86400000) {
          await sleep(waitMs);
          continue;
        }
        throw new Error(`Daily rate limit hit. Retry after ${retryAfter}`);
      }

      // Per-second limit — exponential backoff with jitter
      const baseDelay = Math.pow(2, attempt) * 1000;
      const jitter = baseDelay * 0.2 * Math.random();
      const delay = baseDelay + jitter;
      console.warn(`Rate limited. Retrying in ${Math.round(delay)}ms (attempt ${attempt + 1})`);
      await sleep(delay);
      continue;
    }

    return response;
  }
  throw new Error('Max retries exceeded for Zoom API');
}

function sleep(ms) {
  return new Promise(resolve => setTimeout(resolve, ms));
}
```

## Strategy 2: Proactive Throttling

Monitor the remaining quota and slow down before hitting the limit (this reuses the `sleep` helper from Strategy 1):

```javascript
async function throttledRequest(url, options) {
  const response = await fetch(url, options);

  const remaining = parseInt(response.headers.get('X-RateLimit-Remaining') || '999');
  const limit = parseInt(response.headers.get('X-RateLimit-Limit') || '999');
  const category = response.headers.get('X-RateLimit-Category');

  // Proactive throttling when under 10% quota
  if (remaining < limit * 0.1) {
    const resetTs = response.headers.get('X-RateLimit-Reset');
    if (resetTs) {
      const waitMs = (parseInt(resetTs) * 1000) - Date.now();
      if (waitMs > 0 && waitMs < 10000) {
        console.warn(`[${category}] ${remaining}/${limit} remaining — throttling ${waitMs}ms`);
        await sleep(waitMs);
      }
    } else {
      await sleep(1000);
    }
  }

  return response;
}
```

## Strategy 3: Request Queue (High-Volume)

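For applications making many concurrent requests, a queue can cap both the number of in-flight requests and the rate at which new ones start. It reuses the `sleep` helper from Strategy 1, and `zoom.request` stands for your authenticated API client: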

```javascript
class ZoomRateLimitedQueue {
  constructor(requestsPerSecond = 10, minDelayMs = 100) {
    this.queue = [];
    this.running = 0;
    this.maxConcurrent = requestsPerSecond;
    this.minDelayMs = minDelayMs;
    this.processing = false;
  }

  async add(requestFn) {
    return new Promise((resolve, reject) => {
      this.queue.push({ requestFn, resolve, reject });
      this.process();
    });
  }

  async process() {
    if (this.processing) return;
    this.processing = true;

    while (this.queue.length > 0) {
      if (this.running >= this.maxConcurrent) {
        await sleep(this.minDelayMs);
        continue;
      }

      const { requestFn, resolve, reject } = this.queue.shift();
      this.running++;

      requestFn()
        .then(resolve)
        .catch(reject)
        .finally(() => {
          this.running--;
        });

      await sleep(this.minDelayMs);
    }

    this.processing = false;
  }
}

// Usage: at most 10 in flight, one start every 100ms (10 requests/sec max)
const queue = new ZoomRateLimitedQueue(10, 100);

const userIds = ['user1', 'user2', 'user3', /* ... */];
const results = await Promise.all(
  userIds.map(id =>
    queue.add(() => zoom.request('GET', `/users/${id}`))
  )
);
```

## Best Practices

### 1. Cache GET Responses

```javascript
const cache = new Map();

async function cachedGet(path, ttlMs = 60000) {
  const cached = cache.get(path);
  if (cached && Date.now() - cached.time < ttlMs) {
    return cached.data;
  }
  const data = await zoom.request('GET', path);
  cache.set(path, { data, time: Date.now() });
  return data;
}
```

### 2. Use Webhooks Instead of Polling

```javascript
// DON'T: Poll for meeting status changes
setInterval(async () => {
  const meetings = await zoom.request('GET', `/users/${userId}/meetings`);
}, 60000);

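// DO: Receive webhook events (verify the request signature before trusting the payload)
app.post('/webhook', (req, res) => {
  res.status(200).send(); // Acknowledge first so slow handlers do not delay the response
  handleEvent(req.body);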
});
```

> See **[zoom-webhooks](../../webhooks/SKILL.md)** for webhook implementation.

### 3. Use List Endpoints with Pagination

```javascript
// DON'T: Fetch users one by one (N API calls)
for (const id of userIds) {
  const user = await zoom.request('GET', `/users/${id}`);
}

// DO: Fetch in bulk (1 API call per page)
const allUsers = await zoom.request('GET', '/users?page_size=300');
```
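
A single call returns only one page. The sketch below walks every page, assuming the endpoint returns a `next_page_token` field that is empty on the last page and lists its items under a key such as `users`; `listAll` and its parameters are hypothetical names.

```javascript
// Hypothetical helper: `request(method, path)` resolves to the parsed JSON body.
async function* listAll(request, path, itemsKey, pageSize = 300) {
  let token = '';
  do {
    const params = new URLSearchParams({ page_size: String(pageSize) });
    if (token) params.set('next_page_token', token); // Omitted on the first request

    const page = await request('GET', `${path}?${params}`);
    yield* (page[itemsKey] ?? []);

    token = page.next_page_token; // Assumed empty or absent on the last page
  } while (token);
}
```

Iterate with `for await (const user of listAll((m, p) => zoom.request(m, p), '/users', 'users'))`. At 300 users per page, 1,000 users take 4 calls instead of 1,000.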

### 4. Distribute Bulk Creates Across Users

```javascript
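// Round-robin across hosts to stay under the 100/day per-user limit
const hosts = ['host1@co.com', 'host2@co.com', 'host3@co.com'];
if (meetingsToCreate.length > hosts.length * 100) {
  throw new Error('Not enough hosts for this batch; add hosts or split it across days');
}
let hostIndex = 0;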

for (const meeting of meetingsToCreate) {
  const host = hosts[hostIndex % hosts.length];
  await zoom.request('POST', `/users/${host}/meetings`, meeting);
  hostIndex++;
  await sleep(100); // Prevent per-second burst
}
```

### 5. Use QSS for Quality Data

For Quality of Service data, use the push-based Quality of Service Subscription (QSS) instead of polling the Reports API:
- Streams telemetry via webhooks/WebSocket
- Pushes data 4-6 times per minute
- Drastically reduces API call volume

## Common Gotchas

| Issue | Cause / Solution |
|-------|------------------|
| 429 on your app's first request of the day | Another app on the account already used the shared quota |
| Limits differ from those documented | Check the account type (Free/Pro/Business+) |
| Meeting creation fails at 100/day | Per-user limit; distribute creates across hosts |
| Concurrent DELETE errors | Serialize DELETE operations on the same user |
| Daily limit hit unexpectedly | Heavy and Resource-Intensive requests share one quota |
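
Several of these issues surface as a 429, but each needs a different response. A rough sketch for telling them apart, assuming the header values and the concurrency error message shown earlier in this document; `classify429` and its labels are hypothetical, and matching on message text may break if the wording changes.

```javascript
// Hypothetical helper: `headers` has get(name); `body` is the parsed JSON error, if any.
function classify429(headers, body) {
  const message = body?.message ?? '';

  // Assumed prefix, taken from the lock-key error example
  if (message.startsWith('Too many concurrent requests')) {
    return 'concurrent'; // Serialize operations on this user
  }

  switch (headers.get('X-RateLimit-Type')) {
    case 'Daily-limit':
      return 'daily';      // Wait until Retry-After
    case 'QPS':
      return 'per-second'; // Back off and retry
    default:
      return 'unknown';    // Log headers and body for inspection
  }
}
```

Logging the label together with `X-RateLimit-Category` makes it easier to see which quota is being exhausted.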

## Resources

- **Rate Limits Documentation**: https://developers.zoom.us/docs/api/rest/rate-limits/
- **Detailed Reference**: [references/rate-limits.md](../references/rate-limits.md)
