# GraphQL Queries (Zoom)

Use this when a forum question really comes down to "How do I fetch X without calling 10 REST endpoints?"

## Practical Guidance

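- Treat GraphQL as an alternative query surface, not a replacement for REST. Not every REST resource is available through it, so confirm the resource is in the schema before recommending it.
- Auth is still OAuth; the most common failure mode is an access token that is missing a required scope.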
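
A minimal sketch of the auth point, assuming the usual GraphQL-over-HTTP shape: a JSON `POST` with `query` and `variables`, and the OAuth access token sent as a bearer token. The helper names (`build_request`, `parse_response`, `run_query`, `GraphQLError`) are hypothetical, and the endpoint is left as a parameter; take the real URL and schema from Zoom's documentation.

```python
import json
import urllib.request


class GraphQLError(Exception):
    """Hypothetical error type for a response body that carries `errors`."""


def build_request(endpoint, access_token, query, variables=None):
    # Assumption: the endpoint accepts a JSON POST with `query` and `variables`.
    body = json.dumps({"query": query, "variables": variables or {}})
    return urllib.request.Request(
        endpoint,
        data=body.encode("utf-8"),
        method="POST",
        headers={
            # The OAuth access token goes in a bearer header.
            "Authorization": f"Bearer {access_token}",
            "Content-Type": "application/json",
        },
    )


def parse_response(raw_body):
    payload = json.loads(raw_body)
    # Many GraphQL servers report failures in `errors` even on HTTP 200,
    # so inspect the body before trusting `data`.
    errors = payload.get("errors")
    if errors:
        messages = (e.get("message", "unknown error") for e in errors)
        raise GraphQLError("; ".join(messages))
    return payload.get("data")


def run_query(endpoint, access_token, query, variables=None):
    request = build_request(endpoint, access_token, query, variables)
    # urlopen raises urllib.error.HTTPError for statuses such as 401 or 403.
    with urllib.request.urlopen(request, timeout=30) as response:
        return parse_response(response.read())
```

A missing scope could surface either as an HTTP error or as an entry in `errors`, so ask the poster for both the status code and the full response body.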

## Pitfalls Seen In Forum Threads

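- Confusing GraphQL cursor pagination with the REST `next_page_token`. They are separate mechanisms, so do not pass one where the other is expected.
- Assuming GraphQL replaces webhooks. It does not: a query returns data only when you send it, so event notifications still come from webhooks.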
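
The pagination pitfall is easier to see with the two loops side by side. In this sketch only `next_page_token` comes from the notes above. The GraphQL field names (`edges`, `node`, `pageInfo`, `hasNextPage`, `endCursor`, `after`) are assumed from the Relay cursor-connection convention and may differ in Zoom's schema; the function names and sample pages are hypothetical.

```python
def paginate_rest(fetch_page, items_key):
    """Yield items from a REST list call; fetch_page(token) returns one page."""
    token = None
    while True:
        page = fetch_page(token)
        yield from page[items_key]
        # Assumption: an empty or missing token marks the last page.
        token = page.get("next_page_token")
        if not token:
            return


def paginate_graphql(fetch_connection):
    """Yield nodes; fetch_connection(variables) returns one connection object."""
    cursor = None
    while True:
        # Assumption: Relay-style names; the cursor travels as a query variable.
        connection = fetch_connection({"after": cursor})
        for edge in connection["edges"]:
            yield edge["node"]
        page_info = connection["pageInfo"]
        # Stop on the explicit flag rather than on an empty cursor.
        if not page_info["hasNextPage"]:
            return
        cursor = page_info["endCursor"]


# Hypothetical canned pages, keyed by the token or cursor that requests them.
rest_pages = {
    None: {"users": ["a", "b"], "next_page_token": "t1"},
    "t1": {"users": ["c"], "next_page_token": ""},
}
graphql_pages = {
    None: {
        "edges": [{"node": "a"}, {"node": "b"}],
        "pageInfo": {"hasNextPage": True, "endCursor": "c1"},
    },
    "c1": {
        "edges": [{"node": "c"}],
        "pageInfo": {"hasNextPage": False, "endCursor": "c2"},
    },
}

rest_users = list(paginate_rest(lambda token: rest_pages[token], "users"))
graphql_users = list(paginate_graphql(lambda v: graphql_pages[v["after"]]))
print(rest_users, graphql_users)  # ['a', 'b', 'c'] ['a', 'b', 'c']
```

The last GraphQL page in the sample still has a non-empty `endCursor`, so reusing the REST stop condition ("loop until the token is empty") would request a page that does not exist.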

