# Meeting Lifecycle - Complete CRUD with Webhook Integration

Working examples for the full meeting lifecycle (Create → Update → Start → End → Delete). REST calls create, read, update, and delete meetings; webhook events report when a meeting starts and ends.

## Prerequisites

- Server-to-Server OAuth token (see [Authentication Flows](../concepts/authentication-flows.md))
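- Scopes: `meeting:write`, `meeting:read` (minimum; account-level apps such as Server-to-Server OAuth use the `:admin` variants)
- Node.js 18+ for the JavaScript examples (they use the built-in `fetch`; usage snippets with top-level `await` need an ES module or an async wrapper)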
- Base URL: `https://api.zoom.us/v2`
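
Every example needs an `accessToken`. A minimal sketch of obtaining one, assuming the `https://zoom.us/oauth/token` endpoint and the `account_credentials` grant; `getAccessToken` and `fetchImpl` are hypothetical names. Confirm the details against the Authentication Flows page.

```javascript
// Hypothetical helper: exchange Server-to-Server OAuth credentials for a token.
// Assumption: the token endpoint and grant type used here.
async function getAccessToken({ accountId, clientId, clientSecret }, fetchImpl = fetch) {
  const params = new URLSearchParams({
    grant_type: 'account_credentials',
    account_id: accountId
  });

  // Client credentials are sent as HTTP Basic auth
  const basic = Buffer.from(`${clientId}:${clientSecret}`).toString('base64');

  const response = await fetchImpl(`https://zoom.us/oauth/token?${params}`, {
    method: 'POST',
    headers: { 'Authorization': `Basic ${basic}` }
  });

  if (!response.ok) {
    throw new Error(`Failed to get access token: HTTP ${response.status}`);
  }

  const data = await response.json();
  return data.access_token;
}
```

Access tokens expire, so cache the token and refresh it rather than requesting one per API call.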

## Step 1: Create a Meeting

### Instant Meeting (No Fixed Time)

```bash
curl -X POST "https://api.zoom.us/v2/users/me/meetings" \
  -H "Authorization: Bearer ACCESS_TOKEN" \
  -H "Content-Type: application/json" \
  -d '{
    "topic": "Quick Team Sync",
    "type": 1,
    "settings": {
      "join_before_host": false,
      "waiting_room": true,
      "approval_type": 2
    }
  }'
```

### Scheduled Meeting

```bash
curl -X POST "https://api.zoom.us/v2/users/me/meetings" \
  -H "Authorization: Bearer ACCESS_TOKEN" \
  -H "Content-Type: application/json" \
  -d '{
    "topic": "Q1 Planning Meeting",
    "type": 2,
    "start_time": "2025-03-15T10:00:00Z",
    "duration": 60,
    "timezone": "America/New_York",
    "agenda": "Discuss Q1 goals and milestones",
    "settings": {
      "host_video": true,
      "participant_video": false,
      "join_before_host": false,
      "waiting_room": true,
      "mute_upon_entry": true,
      "approval_type": 2,
      "auto_recording": "cloud",
      "alternative_hosts": "alt.host@example.com"
    }
  }'
```
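
The trailing `Z` in `start_time` marks the value as UTC, so `10:00:00Z` on that date is 6:00 AM in New York, not 10:00 AM. A small sketch for producing this format from a JavaScript `Date`; `toZoomUtc` is a hypothetical helper, and dropping milliseconds simply matches the format used in these examples.

```javascript
// Hypothetical helper: format a Date as yyyy-MM-ddTHH:mm:ssZ (UTC, no milliseconds)
function toZoomUtc(date) {
  return date.toISOString().replace(/\.\d{3}Z$/, 'Z');
}

// 10:00 AM in New York on this date (daylight time, UTC-4)
console.log(toZoomUtc(new Date('2025-03-15T10:00:00-04:00')));
// prints "2025-03-15T14:00:00Z"
```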

### Node.js Example

```javascript
async function createMeeting(accessToken, meetingData) {
  const response = await fetch('https://api.zoom.us/v2/users/me/meetings', {
    method: 'POST',
    headers: {
      'Authorization': `Bearer ${accessToken}`,
      'Content-Type': 'application/json'
    },
    body: JSON.stringify(meetingData)
  });

  if (!response.ok) {
    const error = await response.json();
    throw new Error(`Failed to create meeting: ${error.message}`);
  }

  return await response.json();
}

// Usage
const meetingData = {
  topic: 'Team Standup',
  type: 2,  // Scheduled
  start_time: '2025-03-15T14:00:00Z',
  duration: 30,
  settings: {
    join_before_host: false,
    waiting_room: true
  }
};

const meeting = await createMeeting(accessToken, meetingData);
console.log('Meeting created:', meeting.id);
console.log('Join URL:', meeting.join_url);
```

### Response

```json
{
  "id": 93123456789,
  "uuid": "xyzAbC1234==",
  "host_id": "abc123def456",
  "topic": "Q1 Planning Meeting",
  "type": 2,
  "start_time": "2025-03-15T10:00:00Z",
  "duration": 60,
  "timezone": "America/New_York",
  "created_at": "2025-02-09T12:30:00Z",
  "join_url": "https://zoom.us/j/93123456789",
  "start_url": "https://zoom.us/s/93123456789?zak=...",
  "settings": {
    "host_video": true,
    "participant_video": false,
    "waiting_room": true,
    "auto_recording": "cloud"
  }
}
```
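
The response carries two links: `join_url` is for attendees, while `start_url` embeds the host's `zak` token and should stay private. One way to avoid leaking it is to copy only an allow-list of fields before sharing; `toAttendeeInvite` and the chosen fields are assumptions for illustration.

```javascript
// Hypothetical helper: keep only fields that are safe to send to attendees.
// An allow-list excludes start_url (and any future sensitive field) by default.
function toAttendeeInvite(meeting) {
  const { id, topic, start_time, duration, timezone, join_url } = meeting;
  return { id, topic, start_time, duration, timezone, join_url };
}
```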

### Meeting Types

| Type | Value | Description |
|------|-------|-------------|
| Instant | `1` | Start immediately, no fixed time |
| Scheduled | `2` | Fixed date/time |
| Recurring (no fixed time) | `3` | PMI meetings |
| Recurring (fixed time) | `8` | Series with schedule |
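
The type determines which other fields make sense. A sketch of a client-side check before calling the API, assuming your app wants `start_time` on fixed-time types and `recurrence` on type `8`; `checkMeetingPayload` is hypothetical and these rules are a local convention, not Zoom's own validation.

```javascript
const MEETING_TYPES = { INSTANT: 1, SCHEDULED: 2, RECURRING_OPEN: 3, RECURRING_FIXED: 8 };

// Hypothetical helper: returns a list of problems (empty when the payload looks fine).
// Assumption: these are app-level rules, not the API's validation logic.
function checkMeetingPayload(data) {
  const problems = [];

  if (!Object.values(MEETING_TYPES).includes(data.type)) {
    problems.push(`Unknown type: ${data.type}`);
  }

  const hasFixedTime =
    data.type === MEETING_TYPES.SCHEDULED || data.type === MEETING_TYPES.RECURRING_FIXED;
  if (hasFixedTime && !data.start_time) {
    problems.push('start_time is missing');
  }

  if (data.type === MEETING_TYPES.RECURRING_FIXED && !data.recurrence) {
    problems.push('recurrence is missing');
  }

  return problems;
}
```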

## Step 2: Update a Meeting

### Update Meeting Details

```bash
curl -X PATCH "https://api.zoom.us/v2/meetings/93123456789" \
  -H "Authorization: Bearer ACCESS_TOKEN" \
  -H "Content-Type: application/json" \
  -d '{
    "topic": "Q1 Planning - Updated",
    "start_time": "2025-03-15T14:00:00Z",
    "duration": 90,
    "settings": {
      "waiting_room": false
    }
  }'
```

### Node.js Example

```javascript
async function updateMeeting(accessToken, meetingId, updates) {
  const response = await fetch(`https://api.zoom.us/v2/meetings/${meetingId}`, {
    method: 'PATCH',
    headers: {
      'Authorization': `Bearer ${accessToken}`,
      'Content-Type': 'application/json'
    },
    body: JSON.stringify(updates)
  });

  if (!response.ok) {
    const error = await response.json();
    throw new Error(`Failed to update meeting: ${error.message}`);
  }

  // PATCH returns 204 No Content on success
  return response.status === 204;
}

// Usage
const updates = {
  topic: 'Q1 Planning - Updated Agenda',
  duration: 90
};

await updateMeeting(accessToken, 93123456789, updates);
console.log('Meeting updated successfully');
```

### Partial Updates

Include only the fields you want to change; omitted fields keep their current values:

```javascript
// Only update topic
await updateMeeting(accessToken, meetingId, {
  topic: 'New Topic'
});

// Only update settings
await updateMeeting(accessToken, meetingId, {
  settings: {
    waiting_room: true,
    mute_upon_entry: true
  }
});
```
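
When syncing from another system, you can compute the partial body from the current and desired state. A minimal sketch with a hypothetical `diffUpdates` helper; it assumes only `settings` is diffed key by key (as in the partial `settings` update above) and sends any other changed field whole.

```javascript
// Hypothetical helper: build a PATCH body containing only changed fields
function diffUpdates(current, desired) {
  const changes = {};

  for (const [key, value] of Object.entries(desired)) {
    if (key === 'settings' && current.settings) {
      // Assumption: settings accepts a partial object
      const nested = diffUpdates(current.settings, value);
      if (Object.keys(nested).length > 0) changes.settings = nested;
    } else if (JSON.stringify(value) !== JSON.stringify(current[key])) {
      changes[key] = value;
    }
  }

  return changes;
}
```

If the result is empty, skip the request entirely; updates count toward the per-user daily limit.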

## Step 3: Get Meeting Details

```bash
curl "https://api.zoom.us/v2/meetings/93123456789" \
  -H "Authorization: Bearer ACCESS_TOKEN"
```

### Node.js Example

```javascript
async function getMeeting(accessToken, meetingId) {
  const response = await fetch(
    `https://api.zoom.us/v2/meetings/${meetingId}`,
    {
      headers: {
        'Authorization': `Bearer ${accessToken}`
      }
    }
  );

  if (!response.ok) {
    const error = await response.json();
    throw new Error(`Failed to get meeting: ${error.message}`);
  }

  return await response.json();
}

// Usage
const meeting = await getMeeting(accessToken, 93123456789);
console.log('Meeting:', meeting.topic);
console.log('Start time:', meeting.start_time);
console.log('Join URL:', meeting.join_url);
```

## Step 4: List User's Meetings

```bash
curl "https://api.zoom.us/v2/users/me/meetings?type=scheduled&page_size=30" \
  -H "Authorization: Bearer ACCESS_TOKEN"
```

### Node.js with Pagination

```javascript
async function listAllMeetings(accessToken, userId = 'me') {
  let allMeetings = [];
  let nextPageToken = '';

  while (true) {
    const params = new URLSearchParams({
      type: 'scheduled',
      page_size: 300,
      ...(nextPageToken && { next_page_token: nextPageToken })
    });

    const response = await fetch(
      `https://api.zoom.us/v2/users/${userId}/meetings?${params}`,
      {
        headers: {
          'Authorization': `Bearer ${accessToken}`
        }
      }
    );

    if (!response.ok) {
      const error = await response.json();
      throw new Error(`Failed to list meetings: ${error.message}`);
    }

    const data = await response.json();
    allMeetings = allMeetings.concat(data.meetings);

    nextPageToken = data.next_page_token;
    if (!nextPageToken) break;
  }

  return allMeetings;
}

// Usage
const meetings = await listAllMeetings(accessToken);
console.log(`Found ${meetings.length} meetings`);
meetings.forEach(m => console.log(`- ${m.topic} (${m.start_time})`));
```

### Meeting List Types

| Type | Value | Description |
|------|-------|-------------|
| Scheduled | `scheduled` | Future meetings |
| Live | `live` | Currently active |
| Upcoming | `upcoming` | Within next 30 days |
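
To use these values without buffering every page in memory, the same pagination loop can be written as an async generator that takes the list type as a parameter. A sketch; `iterateMeetings` and `fetchImpl` are hypothetical names.

```javascript
// Hypothetical helper: yield meetings one at a time, fetching pages on demand
async function* iterateMeetings(accessToken, { userId = 'me', type = 'scheduled' } = {}, fetchImpl = fetch) {
  let nextPageToken = '';

  do {
    const params = new URLSearchParams({ type, page_size: '300' });
    if (nextPageToken) params.set('next_page_token', nextPageToken);

    const response = await fetchImpl(
      `https://api.zoom.us/v2/users/${encodeURIComponent(userId)}/meetings?${params}`,
      { headers: { 'Authorization': `Bearer ${accessToken}` } }
    );
    if (!response.ok) {
      throw new Error(`Failed to list meetings: HTTP ${response.status}`);
    }

    const data = await response.json();
    yield* data.meetings;

    // An empty token means this was the last page
    nextPageToken = data.next_page_token;
  } while (nextPageToken);
}
```

Consume it with `for await (const m of iterateMeetings(accessToken, { type: 'live' }))`; breaking out of the loop stops further requests.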

## Step 5: Delete a Meeting

```bash
curl -X DELETE "https://api.zoom.us/v2/meetings/93123456789" \
  -H "Authorization: Bearer ACCESS_TOKEN"
```

### Node.js Example

```javascript
async function deleteMeeting(accessToken, meetingId, options = {}) {
  const params = new URLSearchParams();
  
  // Optional: Cancel single occurrence of recurring meeting
  if (options.occurrenceId) {
    params.append('occurrence_id', options.occurrenceId);
  }
  
  // Optional: Send cancellation email
  if (options.scheduleForReminder !== undefined) {
    params.append('schedule_for_reminder', options.scheduleForReminder);
  }

  const url = `https://api.zoom.us/v2/meetings/${meetingId}${params.toString() ? '?' + params.toString() : ''}`;

  const response = await fetch(url, {
    method: 'DELETE',
    headers: {
      'Authorization': `Bearer ${accessToken}`
    }
  });

  if (!response.ok) {
    const error = await response.json();
    throw new Error(`Failed to delete meeting: ${error.message}`);
  }

  // DELETE returns 204 No Content on success
  return response.status === 204;
}

// Usage
await deleteMeeting(accessToken, 93123456789);
console.log('Meeting deleted successfully');
```
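
End comes before Delete in the lifecycle. A minimal sketch of ending a live meeting, assuming the `PUT /meetings/{meetingId}/status` endpoint with `action: "end"`; `endMeeting` and `fetchImpl` are hypothetical names, so check the Meetings Reference before relying on it.

```javascript
// Hypothetical helper: end a meeting that is in progress.
// Assumption: PUT /meetings/{meetingId}/status accepts { action: 'end' }.
async function endMeeting(accessToken, meetingId, fetchImpl = fetch) {
  const response = await fetchImpl(`https://api.zoom.us/v2/meetings/${meetingId}/status`, {
    method: 'PUT',
    headers: {
      'Authorization': `Bearer ${accessToken}`,
      'Content-Type': 'application/json'
    },
    body: JSON.stringify({ action: 'end' })
  });

  if (!response.ok) {
    const error = await response.json();
    throw new Error(`Failed to end meeting: ${error.message}`);
  }

  return true;
}
```

Call `endMeeting` first, then `deleteMeeting` with the same meeting ID.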

## Webhook Integration

To receive meeting lifecycle events in real time, set up webhooks. See the [Webhook Server Example](webhook-server.md) for a full implementation.

### Key Meeting Events

| Event | When It Fires |
|-------|---------------|
| `meeting.created` | Meeting is created |
| `meeting.updated` | Meeting details changed |
| `meeting.deleted` | Meeting is deleted |
| `meeting.started` | Meeting begins |
| `meeting.ended` | Meeting ends |
| `meeting.participant_joined` | Participant joins |
| `meeting.participant_left` | Participant leaves |
| `recording.completed` | Cloud recording finishes processing |

### Webhook Payload Example

**Event:** `meeting.started`

```json
{
  "event": "meeting.started",
  "event_ts": 1707486720000,
  "payload": {
    "account_id": "abc123",
    "object": {
      "id": "93123456789",
      "uuid": "xyzAbC1234==",
      "host_id": "def456",
      "topic": "Q1 Planning Meeting",
      "type": 2,
      "start_time": "2025-03-15T14:00:00Z",
      "duration": 60,
      "timezone": "America/New_York"
    }
  }
}
```
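
Note that `id` is a string here but a number in the create response. A sketch of tracking lifecycle state from these payloads, normalizing the ID and assuming events can arrive late or more than once; `applyMeetingEvent` and the state names are hypothetical.

```javascript
// Hypothetical mapping from webhook event to a local state name
const STATE_BY_EVENT = {
  'meeting.created': 'scheduled',
  'meeting.started': 'live',
  'meeting.ended': 'ended',
  'meeting.deleted': 'deleted'
};

// Hypothetical helper: update a Map of meetingId -> { state, eventTs }.
// Returns true only when the event changed the stored entry.
function applyMeetingEvent(store, body) {
  const state = STATE_BY_EVENT[body.event];
  if (!state) return false;  // Event does not affect lifecycle state

  const id = String(body.payload.object.id);  // Same key for string or numeric IDs
  const previous = store.get(id);

  // Assumption: delivery may repeat or reorder, so ignore anything not newer
  if (previous && previous.eventTs >= body.event_ts) return false;

  store.set(id, { state, eventTs: body.event_ts });
  return true;
}
```

Occurrences of a recurring meeting share one `id`, so key on `uuid` instead if you need per-occurrence history.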

### Webhook Handler Example

```javascript
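const express = require('express');
const app = express();

// Express.js webhook endpoint (event routing only; verify requests in production)
app.post('/webhook', express.json(), (req, res) => {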
  const { event, payload } = req.body;

  switch (event) {
    case 'meeting.started':
      console.log(`Meeting started: ${payload.object.topic}`);
      // Trigger recording, send notifications, etc.
      break;

    case 'meeting.ended':
      console.log(`Meeting ended: ${payload.object.topic}`);
      // Process analytics, download recordings, etc.
      break;

    case 'recording.completed':
      console.log(`Recording ready: ${payload.object.topic}`);
      // Download recording (see recording-pipeline.md)
      break;

    default:
      console.log(`Unhandled event: ${event}`);
  }

  // Respond with 200 to acknowledge receipt
  res.status(200).send();
});
```
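
The handler above trusts any request it receives. A minimal sketch of the two checks a public endpoint typically needs, assuming the `x-zm-signature` and `x-zm-request-timestamp` headers, a `v0:{timestamp}:{body}` HMAC-SHA256 message, and an `endpoint.url_validation` challenge; the function names are hypothetical, so confirm the scheme against the Webhook Server example.

```javascript
const { createHmac, timingSafeEqual } = require('node:crypto');

function hmacHex(secretToken, message) {
  return createHmac('sha256', secretToken).update(message).digest('hex');
}

// Hypothetical helper. Assumption: signature = "v0=" + HMAC("v0:{timestamp}:{body}")
function isValidSignature(secretToken, timestamp, rawBody, signature) {
  const expected = Buffer.from(`v0=${hmacHex(secretToken, `v0:${timestamp}:${rawBody}`)}`);
  const received = Buffer.from(signature || '');

  // timingSafeEqual throws on unequal lengths, so compare lengths first
  return expected.length === received.length && timingSafeEqual(expected, received);
}

// Hypothetical helper. Assumption: the validation challenge echoes plainToken with its HMAC
function buildValidationResponse(secretToken, plainToken) {
  return { plainToken, encryptedToken: hmacHex(secretToken, plainToken) };
}
```

Sign the raw request body where possible (for example, capture it with the `verify` option of `express.json()`), since re-serializing parsed JSON can change the bytes.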

## Complete Lifecycle Workflow

### Automated Meeting Management

```javascript
class MeetingManager {
  constructor(accessToken) {
    this.accessToken = accessToken;
  }

  async createScheduledMeeting(topic, startTime, duration = 60) {
    const meetingData = {
      topic,
      type: 2,
      start_time: startTime,
      duration,
      settings: {
        join_before_host: false,
        waiting_room: true,
        auto_recording: 'cloud'
      }
    };

    const meeting = await this.createMeeting(meetingData);
    console.log(`Created meeting: ${meeting.id}`);
    
    return meeting;
  }

  async updateMeetingTime(meetingId, newStartTime) {
    await this.updateMeeting(meetingId, {
      start_time: newStartTime
    });
    console.log(`Updated meeting ${meetingId} start time`);
  }

  async cancelMeeting(meetingId) {
    await this.deleteMeeting(meetingId, {
      schedule_for_reminder: true  // Send cancellation email
    });
    console.log(`Cancelled meeting ${meetingId}`);
  }

  async getUpcomingMeetings() {
    const meetings = await this.listAllMeetings();
    const now = new Date();
    
    return meetings.filter(m => {
      const startTime = new Date(m.start_time);
      return startTime > now;
    });
  }

  // Helper methods (implementations from above examples)
  async createMeeting(data) { /* ... */ }
  async updateMeeting(id, updates) { /* ... */ }
  async deleteMeeting(id, options) { /* ... */ }
  async listAllMeetings() { /* ... */ }
}

// Usage
const manager = new MeetingManager(accessToken);

// Create meeting
const meeting = await manager.createScheduledMeeting(
  'Team Standup',
  '2025-03-15T10:00:00Z',
  30
);

// Update if needed
await manager.updateMeetingTime(meeting.id, '2025-03-15T14:00:00Z');

// Get all upcoming meetings
const upcoming = await manager.getUpcomingMeetings();
console.log(`${upcoming.length} upcoming meetings`);

// Cancel if needed
await manager.cancelMeeting(meeting.id);
```

## Common Patterns

### Recurring Meeting Series

```javascript
const recurringMeeting = {
  topic: 'Weekly Team Sync',
  type: 8,  // Recurring with fixed time
  start_time: '2025-03-15T10:00:00Z',
  duration: 30,
  recurrence: {
    type: 2,  // Weekly
    repeat_interval: 1,
    weekly_days: '1,3,5',  // Monday, Wednesday, Friday
    end_times: 20  // 20 occurrences
  }
};

const meeting = await createMeeting(accessToken, recurringMeeting);
```

### Meeting with Registration

```javascript
const meetingWithRegistration = {
  topic: 'Product Demo',
  type: 2,
  start_time: '2025-03-15T14:00:00Z',
  duration: 60,
  settings: {
    approval_type: 0,  // Require registration, approve automatically
    registration_type: 1,  // Register once (relevant for recurring meetings)
    meeting_authentication: false
  }
};

const meeting = await createMeeting(accessToken, meetingWithRegistration);
console.log('Registration URL:', meeting.registration_url);
```
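
Besides sharing the registration URL, you can register attendees programmatically. A minimal sketch, assuming the `POST /meetings/{meetingId}/registrants` endpoint takes `email` and `first_name` and returns a personal `join_url`; `addRegistrant` and `fetchImpl` are hypothetical names.

```javascript
// Hypothetical helper: register one attendee and return their join link.
// Assumption: endpoint path, body fields, and join_url in the response.
async function addRegistrant(accessToken, meetingId, { email, firstName }, fetchImpl = fetch) {
  const response = await fetchImpl(`https://api.zoom.us/v2/meetings/${meetingId}/registrants`, {
    method: 'POST',
    headers: {
      'Authorization': `Bearer ${accessToken}`,
      'Content-Type': 'application/json'
    },
    body: JSON.stringify({ email, first_name: firstName })
  });

  const data = await response.json();
  if (!response.ok) {
    throw new Error(`Failed to add registrant: ${data.message}`);
  }

  return data.join_url;
}
```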

### PMI Meeting

```javascript
const pmiMeeting = {
  topic: 'My Personal Room',
  type: 3,  // Recurring with no fixed time
  settings: {
    use_pmi: true,  // Use the host's Personal Meeting ID instead of a generated ID
    join_before_host: true
  }
};

const meeting = await createMeeting(accessToken, pmiMeeting);
```

## Error Handling

### Per-User Daily Limit

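Create and update operations for meetings and webinars are limited to **100 per day per user** (resets at 00:00 UTC). Waiting a few seconds cannot clear this limit; a short retry like the one below helps only with transient rate limiting and rethrows once its attempts run out.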

```javascript
async function createMeetingWithRetry(accessToken, meetingData, maxRetries = 3) {
  for (let attempt = 1; attempt <= maxRetries; attempt++) {
    try {
      return await createMeeting(accessToken, meetingData);
    } catch (error) {
      if (error.message.includes('Too many requests')) {
        console.log(`Hit per-user limit. Attempt ${attempt}/${maxRetries}`);
        if (attempt < maxRetries) {
          await sleep(5000);  // Wait 5 seconds
          continue;
        }
      }
      throw error;
    }
  }
}
```
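
For the daily limit itself, it is usually better to budget calls locally and defer the overflow until the reset. A sketch under the assumption that this process makes all of a user's create/update calls; `DailyQuota` and `msUntilReset` are hypothetical names.

```javascript
// Hypothetical in-memory counter. Assumption: no other client spends the same quota.
class DailyQuota {
  constructor(limit = 100) {
    this.limit = limit;
    this.usage = new Map();  // userId -> { day, used }
  }

  // Returns true and records the call if the user still has budget today (UTC)
  tryConsume(userId, now = new Date()) {
    const day = now.toISOString().slice(0, 10);
    const entry = this.usage.get(userId);
    const used = entry && entry.day === day ? entry.used : 0;

    if (used >= this.limit) return false;
    this.usage.set(userId, { day, used: used + 1 });
    return true;
  }
}

// Milliseconds until the next 00:00 UTC (Date.UTC rolls over month and year ends)
function msUntilReset(now = new Date()) {
  const next = Date.UTC(now.getUTCFullYear(), now.getUTCMonth(), now.getUTCDate() + 1);
  return next - now.getTime();
}
```

When `tryConsume` returns `false`, queue the job with a delay of `msUntilReset()`. Multiple workers would need a shared store instead of a `Map`.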

### Validation Errors

```javascript
try {
  await createMeeting(accessToken, meetingData);
} catch (error) {
  if (error.message.includes('Invalid field')) {
    console.error('Validation error:', error);
    // Check start_time format, type value, etc.
  } else if (error.message.includes('User does not exist')) {
    console.error('Invalid userId');
  } else {
    throw error;
  }
}
```
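
Branching on message text breaks if the wording changes. A sketch of preserving the HTTP status and error code instead, assuming error bodies are JSON with `code` and `message` fields; `ZoomApiError` and `toZoomError` are hypothetical names.

```javascript
// Hypothetical error type that keeps machine-readable details
class ZoomApiError extends Error {
  constructor(status, code, message) {
    super(message);
    this.name = 'ZoomApiError';
    this.status = status;
    this.code = code;
  }
}

// Assumption: failed responses carry { code, message } as JSON
async function toZoomError(response) {
  let body = {};
  try {
    body = await response.json();
  } catch {
    // Body was empty or not JSON; fall back to the status alone
  }
  return new ZoomApiError(response.status, body.code, body.message || `HTTP ${response.status}`);
}
```

Replace the body of each `if (!response.ok)` block with `throw await toZoomError(response)`, then branch on `error.status` (for example `400`, `404`, `429`) in the caller.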

## Related Documentation

- **[API Architecture](../concepts/api-architecture.md)** - Base URLs, `me` keyword, time formats
- **[Authentication Flows](../concepts/authentication-flows.md)** - Get access tokens
- **[Webhook Server](webhook-server.md)** - Receive meeting events
- **[Recording Pipeline](recording-pipeline.md)** - Download meeting recordings
- **[Meetings Reference](../references/meetings.md)** - Complete endpoint documentation

## Resources

- [Create Meeting API](https://developers.zoom.us/docs/api/rest/reference/zoom-api/methods/#operation/meetingCreate)
- [Update Meeting API](https://developers.zoom.us/docs/api/rest/reference/zoom-api/methods/#operation/meetingUpdate)
- [Meeting Events](https://developers.zoom.us/docs/api/meetings/events/)
