# Recording Pipeline (Webhook -> Download -> Store)

Goal: automatically ingest cloud recordings after meetings end.

## High-Level Steps

1. Subscribe to recording-related webhooks (e.g., `recording.completed`).
2. When a webhook arrives, fetch the list of recording files from the recordings endpoints.
3. Download each file with an authenticated request (`download_url` often requires an `Authorization` header).
4. Store the files in your system (S3, GCS, etc.) and track the ingest status of each one.
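
Steps 2-4 can be sketched as a single handler, shown below as a minimal example. The payload path (`payload.object.uuid`), the per-file `id` field, the storage key layout, and the `fetch_files`, `download`, `store`, and `status` names are assumptions for illustration, so check them against the payloads you actually receive.

```python
from typing import Callable, Dict, List
from urllib.parse import quote


def ingest_recording(
    event: dict,
    fetch_files: Callable[[str], List[dict]],  # hypothetical: calls the recordings endpoint
    download: Callable[[str], bytes],          # hypothetical: authenticated download
    store: Callable[[str, bytes], None],       # hypothetical: writes to S3/GCS/etc.
    status: Dict[str, str],                    # hypothetical: file id -> "stored" or "failed"
) -> List[str]:
    """Ingest the files for one webhook event and return the keys written."""
    if event.get("event") != "recording.completed":
        return []

    # Assumption: the meeting UUID lives at payload.object.uuid.
    meeting_uuid = event["payload"]["object"]["uuid"]
    # Percent-encode the UUID so characters like "/" do not split the key.
    prefix = f"recordings/{quote(meeting_uuid, safe='')}"

    written = []
    for file in fetch_files(meeting_uuid):
        file_id = file["id"]  # Assumption: each file has a stable id.
        if status.get(file_id) == "stored":
            continue  # Already ingested, so a repeated event does no extra work.
        key = f"{prefix}/{file_id}"
        try:
            store(key, download(file["download_url"]))
        except Exception:
            # Record the failure and continue with the remaining files.
            status[file_id] = "failed"
            continue
        status[file_id] = "stored"
        written.append(key)
    return written
```

Tracking status per file makes the handler safe to run more than once for the same event: stored files are skipped and failed files are retried. In production, `status` would be a durable table rather than an in-memory dict.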

## Common Pitfalls

- Requesting `download_url` without attaching a bearer token.
- Not handling redirect responses from `download_url`.
- Assuming a recording is available as soon as the meeting ends (processing adds a delay).
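
One way to guard against the first two pitfalls is a download helper that attaches the token, follows redirects explicitly, and retries with exponential backoff. This is a sketch: the `http_get` and `download` helpers, retry limits, and status-code sets are hypothetical choices.

```python
import time
import urllib.error
import urllib.request
from urllib.parse import urljoin, urlsplit

REDIRECTS = {301, 302, 303, 307, 308}
# 429 and 5xx are treated as transient.
RETRYABLE = {429, 500, 502, 503, 504}


class _NoRedirect(urllib.request.HTTPRedirectHandler):
    def redirect_request(self, req, fp, code, msg, headers, newurl):
        return None  # Surface 3xx responses as HTTPError instead of following them.


def http_get(url, headers):
    """Perform one GET without following redirects: (status, location, body)."""
    opener = urllib.request.build_opener(_NoRedirect)
    request = urllib.request.Request(url, headers=headers)
    try:
        with opener.open(request, timeout=60) as resp:
            return resp.status, None, resp.read()
    except urllib.error.HTTPError as err:
        return err.code, err.headers.get("Location"), b""


def download(url, token, get=http_get, sleep=time.sleep,
             max_redirects=5, max_attempts=4):
    """Hypothetical helper: fetch a download_url and return its bytes."""
    for attempt in range(max_attempts):
        current = url
        for _ in range(max_redirects + 1):
            parts = urlsplit(current)
            host = parts.hostname or ""
            # Send the token only over HTTPS to zoom.us hosts.
            trusted = parts.scheme == "https" and (
                host == "zoom.us" or host.endswith(".zoom.us")
            )
            headers = {"Authorization": f"Bearer {token}"} if trusted else {}
            code, location, body = get(current, headers)
            if code not in REDIRECTS or not location:
                break
            current = urljoin(current, location)  # Location may be relative.
        else:
            raise RuntimeError("too many redirects")

        if code == 200:
            return body
        if code not in RETRYABLE:
            raise RuntimeError(f"download failed with HTTP {code}")
        if attempt < max_attempts - 1:
            sleep(2 ** attempt)  # Wait 1s, 2s, 4s, ... between attempts.
    raise RuntimeError("download failed after retries")
```

Following redirects by hand lets you decide per hop whether the token is sent, which keeps it from leaking to a third-party host. The sketch reads the whole body into memory, so stream large recordings to storage instead.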

