# User Management (Create/List/Update)

This doc covers the recurring "how do I list users / create users / search users" forum questions.

## Common Tasks

- List users with pagination
- Create users (support for `custCreate` and SSO users varies by account settings)
- Update a user's type/license
- Deactivate/delete users
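
A minimal sketch of these tasks, mapping each one to a request. The base URL, endpoint paths, body fields, action names other than `custCreate`, and type codes (`1` Basic, `2` Licensed) are assumptions to check against the current Zoom API reference. `ZoomUsers` and `send_request` are hypothetical names, and you are assumed to already have an OAuth access token.

```python
import json
import urllib.parse
import urllib.request

BASE_URL = "https://api.zoom.us/v2"  # Assumption: verify against the Zoom API reference.


def send_request(req):
    """Send the request and decode JSON; empty bodies (e.g. 204) return None."""
    with urllib.request.urlopen(req, timeout=30) as resp:
        raw = resp.read()
    return json.loads(raw) if raw else None


class ZoomUsers:
    """Hypothetical wrapper; paths, fields, and action names are assumptions."""

    def __init__(self, token, send=send_request):
        self._token = token
        self._send = send  # Injectable so the wrapper can run without network access.

    def _call(self, method, path, params=None, body=None):
        url = BASE_URL + path
        if params:
            url += "?" + urllib.parse.urlencode(params)
        headers = {"Authorization": f"Bearer {self._token}"}
        data = None
        if body is not None:
            data = json.dumps(body).encode("utf-8")
            headers["Content-Type"] = "application/json"
        req = urllib.request.Request(url, data=data, headers=headers, method=method)
        return self._send(req)

    @staticmethod
    def _path(user_id):
        # Escape the ID so it stays a single path segment.
        return "/users/" + urllib.parse.quote(user_id, safe="@")

    def list_users(self, page_size=100):
        """Yield users page by page until no next_page_token is returned."""
        params = {"page_size": page_size}
        while True:
            page = self._call("GET", "/users", params=params)
            yield from page.get("users", [])
            token = page.get("next_page_token")
            if not token:
                return
            params = {"page_size": page_size, "next_page_token": token}

    def create_user(self, email, first_name, last_name, action="create", user_type=1):
        # "custCreate" or "ssoCreate" may be rejected depending on account settings.
        info = {"email": email, "type": user_type,
                "first_name": first_name, "last_name": last_name}
        return self._call("POST", "/users", body={"action": action, "user_info": info})

    def set_user_type(self, user_id, user_type):
        # Assumed type codes: 1 = Basic, 2 = Licensed.
        return self._call("PATCH", self._path(user_id), body={"type": user_type})

    def deactivate_user(self, user_id):
        return self._call("PUT", self._path(user_id) + "/status",
                          body={"action": "deactivate"})

    def delete_user(self, user_id, action="disassociate"):
        # Assumed actions: "disassociate" unlinks the user, "delete" removes them.
        return self._call("DELETE", self._path(user_id), params={"action": action})
```

`list_users` is a generator, so callers can stop early without fetching every page. `delete_user` defaults to the less destructive action so that permanent deletion has to be requested explicitly.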

## Pitfalls

- Choose page size with plan limits in mind: smaller pages mean more requests, and API rate limits vary by plan.
- Many user operations require admin-level scopes.
- "Search by first name" is not always supported as a direct filter; you may need to page and filter client-side.
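
The page-and-filter approach might look like this sketch. `find_by_first_name` and `fetch_page` are hypothetical: `fetch_page` stands in for whatever performs your authenticated list-users request. The `users`, `first_name`, `page_size`, and `next_page_token` names are assumptions to confirm against the Zoom API reference.

```python
def find_by_first_name(fetch_page, first_name, page_size=100):
    """Yield users whose first name matches, ignoring case.

    fetch_page is a hypothetical callable: it takes query params and returns
    one decoded page. Field names below are assumptions.
    """
    target = first_name.strip().casefold()
    params = {"page_size": page_size}
    while True:
        page = fetch_page(params)
        for user in page.get("users", []):
            # first_name may be missing or null, so fall back to an empty string.
            if (user.get("first_name") or "").strip().casefold() == target:
                yield user
        # Stop on a missing token, not on a short page.
        token = page.get("next_page_token")
        if not token:
            return
        params = {"page_size": page_size, "next_page_token": token}


if __name__ == "__main__":
    # Stub pages keyed by token, standing in for real API responses.
    stub = {
        None: {"users": [{"id": "u1", "first_name": "Ana"},
                         {"id": "u2", "first_name": "Ben"}],
               "next_page_token": "p2"},
        "p2": {"users": [{"id": "u3", "first_name": "ana"}],
               "next_page_token": ""},
    }
    matches = find_by_first_name(lambda p: stub[p.get("next_page_token")], "Ana")
    print([u["id"] for u in matches])  # prints ['u1', 'u3']
```

A full search walks the entire user list, so on large accounts it may be worth caching the list rather than re-paging for every lookup.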

