# Webhook Server - Express.js with CRC Validation and Signature Verification

Production-ready webhook server implementation for receiving Zoom webhook events with CRC (Challenge-Response Check) validation and HMAC signature verification.

> **For comprehensive webhook documentation**, see the **[webhooks skill](../../webhooks/SKILL.md)**.

## Quick Start

### 1. Install Dependencies

```bash
npm install express body-parser crypto
```

### 2. Basic Webhook Server

```javascript
const express = require('express');
const crypto = require('crypto');
const app = express();

// Zoom webhook secret token (from your app's Feature page)
const WEBHOOK_SECRET_TOKEN = process.env.ZOOM_WEBHOOK_SECRET;

// Fail at startup: without the secret no webhook request can be validated or verified
if (!WEBHOOK_SECRET_TOKEN) {
  throw new Error('ZOOM_WEBHOOK_SECRET environment variable is required');
}

// Parse JSON bodies into req.body
app.use(express.json());

// Webhook endpoint: answers CRC challenges, dispatches signed events,
// and rejects everything else with 401
function receiveWebhook(req, res) {
  const { event, payload } = req.body;

  // CRC (Challenge-Response Check) requests have their own response format
  const isValidationRequest = event === 'endpoint.url_validation';
  if (isValidationRequest) {
    return handleCRC(req, res);
  }

  if (verifySignature(req)) {
    handleEvent(event, payload);
    // Zoom expects a 200 within 3 seconds
    return res.status(200).send();
  }

  console.error('Invalid signature');
  return res.status(401).send('Unauthorized');
}

app.post('/webhook', receiveWebhook);

// Start accepting requests and log once the port is bound
const announceStartup = () => console.log('Webhook server running on port 3000');

app.listen(3000, announceStartup);
```

## CRC (Challenge-Response Check) Validation

When you add or change a webhook URL, Zoom sends it a validation request. You must respond within 3 seconds.

### CRC Flow

1. Zoom sends POST with `event: "endpoint.url_validation"`
2. Your server computes the hex-encoded HMAC-SHA256 of `plainToken`, using your webhook secret token as the key
3. Respond with JSON containing both `plainToken` and `encryptedToken`

### Implementation

```javascript
/**
 * Answer a CRC challenge with the plainToken and its HMAC-SHA256 hex digest.
 * Responds 400 when the token is missing, not a string, or unsafe to sign.
 * @param {object} req - Express request; reads req.body.payload.plainToken
 * @param {object} res - Express response
 */
function handleCRC(req, res) {
  const plainToken = req.body.payload?.plainToken;

  // This handler runs before signature verification and uses the same secret.
  // Hashing a token shaped like `v0:{timestamp}:{body}` would hand the caller
  // a valid signature for a forged event, so refuse it.
  if (typeof plainToken !== 'string' || plainToken.startsWith('v0:')) {
    res.status(400).send('Bad Request');
    return;
  }

  // Hash the plainToken with HMAC-SHA256
  const encryptedToken = crypto
    .createHmac('sha256', WEBHOOK_SECRET_TOKEN)
    .update(plainToken)
    .digest('hex');

  // Respond within 3 seconds
  res.status(200).json({
    plainToken,
    encryptedToken
  });

  console.log('CRC validation successful');
}
```

### CRC Request Example

```json
{
  "event": "endpoint.url_validation",
  "payload": {
    "plainToken": "qgg8vlvZRS6UYooatFL8Aw"
  },
  "event_ts": 1654503849680
}
```

### CRC Response Example

```json
{
  "plainToken": "qgg8vlvZRS6UYooatFL8Aw",
  "encryptedToken": "23a89b634c017e5364a1c8d9c8ea909b60dd5599e2bb04bb1558d9c3a121faa5"
}
```

## Signature Verification

Verify that webhook requests actually come from Zoom by checking the HMAC signature.

### Signature Verification Flow

1. Extract `x-zm-signature` and `x-zm-request-timestamp` headers
2. Construct message: `v0:{timestamp}:{body}`
3. Hash the message with HMAC-SHA256, using your webhook secret token as the key, and hex-encode the result
4. Prepend `v0=` to the hash
5. Compare with `x-zm-signature` header

### Implementation

```javascript
/**
 * Check the x-zm-signature header against an HMAC-SHA256 of the request.
 * @param {object} req - Express request; reads req.headers and req.body
 * @returns {boolean} true only when both headers are present and the signature matches
 */
function verifySignature(req) {
  const signature = req.headers['x-zm-signature'];
  const timestamp = req.headers['x-zm-request-timestamp'];

  if (!signature || !timestamp) {
    console.error('Missing signature headers');
    return false;
  }

  // Construct the message
  const message = `v0:${timestamp}:${JSON.stringify(req.body)}`;

  // Hash the message
  const hashForVerify = crypto
    .createHmac('sha256', WEBHOOK_SECRET_TOKEN)
    .update(message)
    .digest('hex');

  // Prepend v0=
  const expected = Buffer.from(`v0=${hashForVerify}`);
  const received = Buffer.from(signature);

  // Compare in constant time; timingSafeEqual throws on a length mismatch, so check that first
  return received.length === expected.length && crypto.timingSafeEqual(received, expected);
}
```

### Signature Headers Example

```http
POST /webhook HTTP/1.1
Host: example.com
x-zm-signature: v0=a05d830fa017433bc47887f835a00b9ff33d3882f22f63a2986a8es270341
x-zm-request-timestamp: 1658940994
Content-Type: application/json

{"event":"meeting.started","payload":{...}}
```

## Event Handling

### Event Router

```javascript
/**
 * Route a webhook event to its handler; unknown events are only logged.
 * @param {string} event - Event name from the webhook body
 * @param {object} payload - Event payload passed through to the handler
 */
function handleEvent(event, payload) {
  switch (event) {
    case 'meeting.created':
      handleMeetingCreated(payload);
      break;

    case 'meeting.started':
      handleMeetingStarted(payload);
      break;

    case 'meeting.ended':
      handleMeetingEnded(payload);
      break;

    case 'meeting.participant_joined':
      handleParticipantJoined(payload);
      break;

    case 'recording.completed':
      handleRecordingCompleted(payload);
      break;

    default:
      console.log(`Unhandled event: ${event}`);
  }
}

// Log a newly created meeting
function handleMeetingCreated(payload) {
  const { id, topic } = payload.object;
  console.log(`Meeting created: ${topic} (ID: ${id})`);

  // Your logic: Sync calendars, send invitations, etc.
}
```

### Event Handlers

```javascript
function handleMeetingStarted(payload) {
  const { id, uuid, topic, start_time } = payload.object;
  console.log(`Meeting started: ${topic} (ID: ${id})`);
  
  // Your logic: Send notifications, start recording, etc.
  // Example: Trigger auto-recording
  // await startCloudRecording(id);
}

function handleMeetingEnded(payload) {
  const { id, uuid, topic, duration } = payload.object;
  console.log(`Meeting ended: ${topic} (Duration: ${duration}min)`);
  
  // Your logic: Process analytics, trigger workflows, etc.
}

function handleRecordingCompleted(payload) {
  const { id, uuid, topic, recording_files } = payload.object;
  console.log(`Recording ready: ${topic}`);
  
  // Download recordings (see recording-pipeline.md)
  recording_files.forEach(file => {
    console.log(`- ${file.file_type}: ${file.download_url}`);
    // downloadRecording(file.download_url, file.id);
  });
}

// Log the name of a participant who joined a meeting
function handleParticipantJoined(payload) {
  const participant = payload.object.participant;
  const summary = `Participant joined: ${participant.user_name}`;
  console.log(summary);

  // Add your logic here: attendance tracking, welcome messages, etc.
}
```

## Complete Production Server

```javascript
const express = require('express');
const crypto = require('crypto');
const app = express();

const WEBHOOK_SECRET_TOKEN = process.env.ZOOM_WEBHOOK_SECRET;
const PORT = process.env.PORT || 3000;

// Fail at startup: without the secret no webhook request can be validated or verified
if (!WEBHOOK_SECRET_TOKEN) {
  throw new Error('ZOOM_WEBHOOK_SECRET environment variable is required');
}

// Middleware: parse JSON bodies into req.body
app.use(express.json());

// Request logging: timestamp, method and path
app.use((req, res, next) => {
  console.log(`${new Date().toISOString()} - ${req.method} ${req.path}`);
  next();
});

// Run the event handler on a later event-loop turn so the response is not delayed
function scheduleEvent(event, payload) {
  const logFailure = (err) => {
    console.error('Error handling event:', err);
  };

  setImmediate(() => {
    handleEvent(event, payload).catch(logFailure);
  });
}

// Webhook endpoint: CRC challenges, signed events (200), unsigned requests (401), errors (500)
async function receiveWebhook(req, res) {
  try {
    const { event, payload, event_ts } = req.body;

    const isValidationRequest = event === 'endpoint.url_validation';
    if (isValidationRequest) {
      return handleCRC(req, res);
    }

    if (verifySignature(req)) {
      console.log(`Event received: ${event} at ${new Date(event_ts)}`);
      scheduleEvent(event, payload);
      // Acknowledge right away; Zoom expects a reply within 3 seconds
      return res.status(200).send();
    }

    console.error('Signature verification failed');
    return res.status(401).send('Unauthorized');
  } catch (err) {
    console.error('Webhook error:', err);
    return res.status(500).send('Internal Server Error');
  }
}

app.post('/webhook', receiveWebhook);

// CRC validation: reply with the plainToken and its HMAC-SHA256 hex digest,
// or 400 when the token is missing, not a string, or unsafe to sign
function handleCRC(req, res) {
  const plainToken = req.body.payload?.plainToken;

  // This handler runs before signature verification and uses the same secret.
  // Hashing a token shaped like `v0:{timestamp}:{body}` would hand the caller
  // a valid signature for a forged event, so refuse it.
  if (typeof plainToken !== 'string' || plainToken.startsWith('v0:')) {
    res.status(400).send('Bad Request');
    return;
  }

  const encryptedToken = crypto
    .createHmac('sha256', WEBHOOK_SECRET_TOKEN)
    .update(plainToken)
    .digest('hex');

  res.status(200).json({ plainToken, encryptedToken });
  console.log('CRC validation successful');
}

// Signature verification: true only when both headers are present and
// x-zm-signature matches the HMAC-SHA256 of `v0:{timestamp}:{body}`
function verifySignature(req) {
  const signature = req.headers['x-zm-signature'];
  const timestamp = req.headers['x-zm-request-timestamp'];

  if (!signature || !timestamp) {
    return false;
  }

  const message = `v0:${timestamp}:${JSON.stringify(req.body)}`;

  const hashForVerify = crypto
    .createHmac('sha256', WEBHOOK_SECRET_TOKEN)
    .update(message)
    .digest('hex');

  const expected = Buffer.from(`v0=${hashForVerify}`);
  const received = Buffer.from(signature);

  // Compare in constant time; timingSafeEqual throws on a length mismatch, so check that first
  return received.length === expected.length && crypto.timingSafeEqual(received, expected);
}

// Event handler: await the handler registered for the event, or log it as unhandled
async function handleEvent(event, payload) {
  // Register more event handlers here as needed
  const handlers = new Map([
    ['meeting.started', handleMeetingStarted],
    ['meeting.ended', handleMeetingEnded],
    ['recording.completed', handleRecordingCompleted]
  ]);

  const handler = handlers.get(event);
  if (!handler) {
    console.log(`Unhandled event: ${event}`);
    return;
  }

  await handler(payload);
}

// Log the topic of a meeting that just started
async function handleMeetingStarted(payload) {
  const summary = `Meeting started: ${payload.object.topic}`;
  console.log(summary);
  // Add your business logic here
}

// Log the topic of a meeting that just ended
async function handleMeetingEnded(payload) {
  const summary = `Meeting ended: ${payload.object.topic}`;
  console.log(summary);
  // Add your business logic here
}

// Log the topic of a meeting whose recording finished
async function handleRecordingCompleted(payload) {
  const summary = `Recording completed: ${payload.object.topic}`;
  console.log(summary);
  // Add download logic here (see recording-pipeline.md)
}

// Health check: always reports ok together with the current time
function reportHealth(req, res) {
  const timestamp = new Date().toISOString();
  res.status(200).json({ status: 'ok', timestamp });
}

app.get('/health', reportHealth);

// Start server (keep the handle so it can be closed on shutdown)
const server = app.listen(PORT, () => {
  console.log(`Webhook server running on port ${PORT}`);
  console.log(`Webhook endpoint: ${process.env.PUBLIC_BASE_URL || 'https://YOUR_PUBLIC_BASE_URL'}/webhook`);
});

// Graceful shutdown: stop accepting connections and let in-flight requests finish.
// Background work scheduled after a response was sent is not awaited here.
process.on('SIGTERM', () => {
  console.log('SIGTERM received, shutting down gracefully');
  server.close(() => process.exit(0));

  // Do not hang forever if a connection never closes
  setTimeout(() => process.exit(1), 10 * 1000).unref();
});
```

## Webhook Retry Policy

Zoom automatically retries failed webhooks **3 times** with exponential backoff:

1. **First retry**: 5 minutes after initial failure
2. **Second retry**: 20 minutes after first retry
3. **Third retry**: 60 minutes after second retry

### Retry Conditions

Zoom retries for:
- HTTP status codes ≥ 500
- Network errors (connection refused, timeout, etc.)

Zoom does **NOT** retry for:
- HTTP status codes 200-299 (success)
- HTTP status codes 300-399 (redirects)
- HTTP status codes 400-499 (client errors)

### Handling Retries

```javascript
// Track processed events to avoid duplicate processing (in-memory, per process)
const processedEvents = new Set();

app.post('/webhook', async (req, res) => {
  let eventId;

  try {
    const { event, event_ts, payload } = req.body;

    // CRC challenges need their own response and must not be deduplicated
    if (event === 'endpoint.url_validation') {
      return handleCRC(req, res);
    }

    // Verify first so unsigned requests can neither run handlers nor fill the set
    if (!verifySignature(req)) {
      return res.status(401).send('Unauthorized');
    }

    // Create unique event ID
    eventId = `${event}-${event_ts}-${payload.object?.id || ''}`;

    // Check if already processed (duplicate due to retry)
    if (processedEvents.has(eventId)) {
      console.log(`Duplicate event: ${eventId}`);
      return res.status(200).send();  // Still return 200
    }

    // Mark before handling so a retry arriving mid-processing is treated as a duplicate
    processedEvents.add(eventId);

    // Await so failures from sync and async handlers both reach the catch below;
    // keep handlers short to stay within the 3-second response limit
    await handleEvent(event, payload);

    res.status(200).send();

    // Clean up old entries after 2 hours (longer than the full retry schedule)
    setTimeout(() => processedEvents.delete(eventId), 2 * 60 * 60 * 1000);
  } catch (error) {
    // Forget the event and return 500 so Zoom's retry is processed instead of skipped
    processedEvents.delete(eventId);
    console.error('Webhook error:', error);
    res.status(500).send('Internal Server Error');
  }
});
```

## Webhook Revalidation

Zoom automatically revalidates webhook endpoints every **72 hours**. If revalidation fails 6 consecutive times, Zoom disables the webhook.

### Revalidation Notifications

- **2 failures**: First email notification
- **4 failures**: Second email notification
- **6 failures**: Webhook disabled

### Ensure Uptime

```javascript
// Health check with monitoring: 503 when a dependency check fails, 200 otherwise
function reportDependencyHealth(req, res) {
  const dependenciesOk = checkDependencies();
  const timestamp = new Date().toISOString();

  if (!dependenciesOk) {
    res.status(503).json({ status: 'unhealthy', timestamp });
    return;
  }

  res.status(200).json({ status: 'ok', timestamp, uptime: process.uptime() });
}

app.get('/health', reportDependencyHealth);

// Report healthy when every registered check passes (true while the list is empty)
function checkDependencies() {
  // Add synchronous checks here: database connection, external APIs, etc.
  const checks = [];
  return checks.every((check) => check());
}
```

## Environment Variables

```bash
# .env
ZOOM_WEBHOOK_SECRET=your_webhook_secret_token_here
PORT=3000
NODE_ENV=production
```

### Loading Environment Variables

```javascript
require('dotenv').config();

const { ZOOM_WEBHOOK_SECRET: WEBHOOK_SECRET_TOKEN } = process.env;

// Abort startup when the secret is unset or empty
const isSecretMissing = !WEBHOOK_SECRET_TOKEN;
if (isSecretMissing) {
  throw new Error('ZOOM_WEBHOOK_SECRET environment variable is required');
}
```

## Deployment

### Requirements

1. **HTTPS required** - Zoom only sends to HTTPS endpoints
2. **Public URL** - Endpoint must be publicly accessible
3. **TLS 1.2+** - Valid certificate from a Certificate Authority (CA)
4. **FQDN** - Fully qualified domain name (not IP address)
5. **Response time** - Respond within 3 seconds

### Deployment Options

- **Heroku**: `git push heroku main`
- **AWS Lambda**: Use API Gateway + Lambda function
- **Vercel/Netlify**: Serverless functions
- **Self-hosted**: Nginx + Node.js + Let's Encrypt

### ngrok for Local Development

```bash
# Install ngrok globally
npm install -g ngrok

# Start your server (assumes it is saved as server.js)
node server.js

# In another terminal, expose the server on a public URL;
# the port must match the one the server listens on
ngrok http 3000

# Use the HTTPS URL plus the /webhook path in the Zoom webhook configuration
# Example: https://abc123.ngrok.io/webhook
```

## Testing

### Test CRC Validation

```bash
# Send a sample CRC challenge to the webhook endpoint
WEBHOOK_BASE_URL="http://YOUR_DEV_HOST:3000"

CRC_BODY='{
    "event": "endpoint.url_validation",
    "payload": {
      "plainToken": "test_token_123"
    },
    "event_ts": 1654503849680
  }'

curl --request POST \
  --header "Content-Type: application/json" \
  --data "$CRC_BODY" \
  "$WEBHOOK_BASE_URL/webhook"
```

Expected response:
```json
{
  "plainToken": "test_token_123",
  "encryptedToken": "..."
}
```

### Test Event Handling

```bash
# Sign and send the same body; any difference makes verification fail.
# Keep it compact JSON, because the server signs JSON.stringify(req.body).
BODY='{"event":"meeting.started","payload":{"object":{"id":"123","topic":"Test Meeting"}}}'

# Generate valid signature
TIMESTAMP=$(date +%s)
MESSAGE="v0:${TIMESTAMP}:${BODY}"
# xxd -p wraps long output across lines, so strip the newlines from the digest
SIGNATURE="v0=$(printf '%s' "$MESSAGE" | openssl dgst -sha256 -hmac "YOUR_SECRET" -binary | xxd -p | tr -d '\n')"

WEBHOOK_BASE_URL="http://YOUR_DEV_HOST:3000"

curl -X POST "$WEBHOOK_BASE_URL/webhook" \
  -H "Content-Type: application/json" \
  -H "x-zm-signature: $SIGNATURE" \
  -H "x-zm-request-timestamp: $TIMESTAMP" \
  -d "$BODY"
```

## Common Event Types

| Event | Description |
|-------|-------------|
| `meeting.created` | Meeting created |
| `meeting.updated` | Meeting details changed |
| `meeting.deleted` | Meeting deleted |
| `meeting.started` | Meeting begins |
| `meeting.ended` | Meeting ends |
| `meeting.participant_joined` | Participant joins |
| `meeting.participant_left` | Participant leaves |
| `recording.completed` | Cloud recording ready |
| `recording.transcript_completed` | Transcript ready |
| `user.created` | User created |
| `user.updated` | User updated |
| `user.deleted` | User deleted |

> **See complete event catalog**: [webhooks skill](../../webhooks/SKILL.md)

## Related Documentation

- **[webhooks skill](../../webhooks/SKILL.md)** - Comprehensive webhook documentation
- **[Recording Pipeline](recording-pipeline.md)** - Download recordings from webhook events
- **[Meeting Lifecycle](meeting-lifecycle.md)** - Create/update/delete meetings
- **[Common Issues](../troubleshooting/common-issues.md)** - Webhook troubleshooting

## Resources

- [Using Webhooks](https://developers.zoom.us/docs/api/webhooks/)
- [Webhook Sample App](https://github.com/zoom/webhook-sample-node.js)
- [Event Reference](https://developers.zoom.us/docs/api/rest/webhook-reference/)
