# Zoom Accounts API

Authoritative endpoint inventory for Accounts. This file mirrors the official Zoom API Hub OpenAPI document for this product area.

## Canonical Source

- OpenAPI JSON: https://developers.zoom.us/api-hub/accounts/methods/endpoints.json
- Base URL: `https://api.zoom.us/v2`
- Authentication details: [authentication.md](authentication.md)
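
Every endpoint in this file is a path template relative to the base URL. The following minimal sketch shows one way to turn a template into a request URL. The `build_url` helper and the placeholder IDs are hypothetical, not part of any Zoom SDK.

```python
import re
from urllib.parse import quote

BASE_URL = "https://api.zoom.us/v2"


def build_url(template: str, **params: str) -> str:
    """Hypothetical helper: fill {name} placeholders and prepend BASE_URL."""

    def fill(match):
        name = match.group(1)
        if name not in params:
            raise KeyError(f"missing path parameter: {name}")
        # safe="" also encodes "/", so a value cannot add extra path segments.
        return quote(str(params[name]), safe="")

    return BASE_URL + re.sub(r"\{(\w+)\}", fill, template)


# ROLE_ID and MEMBER_ID are placeholder values.
url = build_url(
    "/roles/{roleId}/members/{memberId}", roleId="ROLE_ID", memberId="MEMBER_ID"
)
print(url)  # https://api.zoom.us/v2/roles/ROLE_ID/members/MEMBER_ID
```

Raising on a missing parameter keeps a literal `{roleId}` from ever reaching the API.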

## Notes

- Endpoint methods and paths below are generated from the official Zoom API Hub `paths` object.
- Scopes are defined per operation and often use granular names. Check the API Hub operation page for the exact scopes before implementing a call.
- Use this file for endpoint discovery and inventory. Use `../examples/` for orchestration patterns, not as the canonical source of path names.
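
As a quick cross-check on scopes, the sketch below looks up an operation by its ID in a parsed OpenAPI document. It assumes scopes are listed in the standard OpenAPI `security` field, which may not hold for every Zoom operation. The `scopes_for` helper, the `example_oauth` scheme, and the scope names are hypothetical.

```python
HTTP_METHODS = {"get", "put", "post", "delete", "patch"}


def scopes_for(spec: dict, operation_id: str) -> list:
    """Hypothetical helper: return the sorted scopes declared for one operation."""
    for path_item in spec["paths"].values():
        for method, op in path_item.items():
            # Path items can also hold non-operation keys such as "parameters".
            if method in HTTP_METHODS and op.get("operationId") == operation_id:
                # Assumption: scopes live in `security`; the operation-level
                # value overrides the document-level default.
                requirements = op.get("security", spec.get("security", []))
                return sorted(
                    {s for req in requirements for names in req.values() for s in names}
                )
    raise KeyError(f"unknown operationId: {operation_id}")


# Tiny stand-in for endpoints.json; scheme and scope names are made up.
sample_spec = {
    "paths": {
        "/roles": {
            "get": {
                "operationId": "roles",
                "security": [{"example_oauth": ["example:read", "example:admin"]}],
            }
        }
    }
}
print(scopes_for(sample_spec, "roles"))  # ['example:admin', 'example:read']
```

Treat the result as a hint; the API Hub operation page remains the reference for scopes.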

## Coverage

| Metric | Value |
|--------|-------|
| Endpoint operations | 59 |
| Path templates | 46 |
| Tags | 6 |

## Tag Index

| Tag | Operations |
|-----|------------|
| Accounts | 11 |
| Dashboards | 26 |
| Data Requests | 5 |
| Information Barriers | 5 |
| Roles | 8 |
| Survey Management | 4 |
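
The coverage and tag counts can be recomputed from the OpenAPI `paths` object to detect drift. This is a sketch of one way to count, not necessarily how these tables were generated. The `summarize` helper is hypothetical, and the inline sample stands in for the parsed `endpoints.json`.

```python
from collections import Counter

HTTP_METHODS = {"get", "put", "post", "delete", "patch"}


def summarize(spec: dict) -> dict:
    """Hypothetical helper: count operations, path templates, and tags."""
    operations = 0
    per_tag = Counter()
    for path_item in spec["paths"].values():
        for method, op in path_item.items():
            if method in HTTP_METHODS:
                operations += 1
                # An operation with several tags is counted once per tag.
                per_tag.update(op.get("tags", []))
    return {
        "operations": operations,
        "paths": len(spec["paths"]),
        "tags": len(per_tag),
        "per_tag": dict(per_tag),
    }


# Small excerpt-shaped sample: three operations across two path templates.
sample_spec = {
    "paths": {
        "/roles": {"get": {"tags": ["Roles"]}, "post": {"tags": ["Roles"]}},
        "/surveys": {"get": {"tags": ["Survey Management"]}},
    }
}
summary = summarize(sample_spec)
print(summary["operations"], summary["paths"], summary["tags"])  # 3 2 2
```

Operations outnumber path templates because one template can expose several methods, as `/roles` does with GET and POST.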

## Endpoints by Tag

### Accounts

| Method | Endpoint | Summary | Operation ID |
|--------|----------|---------|-------------|
| GET | `/accounts/{accountId}/lock_settings` | Get locked settings | `getAccountLockSettings` |
| PATCH | `/accounts/{accountId}/lock_settings` | Update locked settings | `UpdateLockedSettings` |
| GET | `/accounts/{accountId}/managed_domains` | Get an account's managed domains | `accountManagedDomain` |
| PUT | `/accounts/{accountId}/owner` | Update the account owner | `UpdateTheAccountOwner` |
| GET | `/accounts/{accountId}/settings` | Get account settings | `accountSettings` |
| PATCH | `/accounts/{accountId}/settings` | Update account settings | `accountSettingsUpdate` |
| GET | `/accounts/{accountId}/settings/registration` | Get an account's webinar registration settings | `accountSettingsRegistration` |
| PATCH | `/accounts/{accountId}/settings/registration` | Update an account's webinar registration settings | `accountSettingsRegistrationUpdate` |
| DELETE | `/accounts/{accountId}/settings/virtual_backgrounds` | Delete virtual background files | `delVB` |
| POST | `/accounts/{accountId}/settings/virtual_backgrounds` | Upload virtual background files | `uploadVB` |
| GET | `/accounts/{accountId}/trusted_domains` | Get an account's trusted domains | `accountTrustedDomain` |
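
The settings endpoints pair a GET with a PATCH on the same path. A minimal sketch of building the `accountSettingsUpdate` request, assuming the PATCH accepts a partial nested JSON object and a bearer token. The helpers, setting names, and token are hypothetical, and the request is built but not sent.

```python
import json
from urllib.parse import quote
from urllib.request import Request

BASE_URL = "https://api.zoom.us/v2"


def changed_fields(current: dict, desired: dict) -> dict:
    """Hypothetical helper: keep only keys whose desired value differs."""
    patch = {}
    for key, value in desired.items():
        old = current.get(key)
        if isinstance(value, dict) and isinstance(old, dict):
            nested = changed_fields(old, value)
            if nested:  # Skip groups with no differences.
                patch[key] = nested
        elif key not in current or value != old:
            patch[key] = value
    return patch


def settings_patch(account_id: str, token: str, patch: dict) -> Request:
    """Hypothetical helper: build (but do not send) the PATCH request."""
    return Request(
        f"{BASE_URL}/accounts/{quote(account_id, safe='')}/settings",
        data=json.dumps(patch).encode("utf-8"),  # Assumption: partial JSON body.
        method="PATCH",
        headers={
            "Authorization": f"Bearer {token}",
            "Content-Type": "application/json",
        },
    )


# Made-up setting names; `current` would come from the matching GET.
current = {"group_a": {"flag_x": True, "flag_y": False}}
desired = {"group_a": {"flag_x": True, "flag_y": True}}
patch = changed_fields(current, desired)  # {'group_a': {'flag_y': True}}
request = settings_patch("ACCOUNT_ID", "ACCESS_TOKEN", patch)
```

Sending only the changed fields reduces the chance of overwriting settings another admin modified in the meantime.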

### Dashboards

| Method | Endpoint | Summary | Operation ID |
|--------|----------|---------|-------------|
| GET | `/metrics/chat` | Get chat metrics | `dashboardChat` |
| GET | `/metrics/client/feedback` | List Zoom meetings client feedback | `dashboardClientFeedback` |
| GET | `/metrics/client/feedback/{feedbackId}` | Get Zoom meetings client feedback | `dashboardClientFeedbackDetail` |
| GET | `/metrics/client/satisfaction` | List client meeting satisfaction | `listMeetingSatisfaction` |
| GET | `/metrics/client_versions` | List the client versions | `getClientVersions` |
| GET | `/metrics/crc` | Get CRC port usage | `dashboardCRC` |
| GET | `/metrics/issues/zoomrooms` | Get top 25 Zoom Rooms with issues | `dashboardIssueZoomRoom` |
| GET | `/metrics/issues/zoomrooms/{zoomroomId}` | Get issues of Zoom Rooms | `dashboardIssueDetailZoomRoom` |
| GET | `/metrics/meetings` | List meetings | `dashboardMeetings` |
| GET | `/metrics/meetings/{meetingId}` | Get meeting details | `dashboardMeetingDetail` |
| GET | `/metrics/meetings/{meetingId}/participants` | List meeting participants | `dashboardMeetingParticipants` |
| GET | `/metrics/meetings/{meetingId}/participants/qos` | List meeting participants QoS | `dashboardMeetingParticipantsQOS` |
| GET | `/metrics/meetings/{meetingId}/participants/satisfaction` | Get post-meeting feedback | `participantFeedback` |
| GET | `/metrics/meetings/{meetingId}/participants/sharing` | Get meeting sharing/recording details | `dashboardMeetingParticipantShare` |
| GET | `/metrics/meetings/{meetingId}/participants/{participantId}/qos` | Get meeting participant QoS | `dashboardMeetingParticipantQOS` |
| GET | `/metrics/quality` | Get meeting quality scores | `dashboardQuality` |
| GET | `/metrics/webinars` | List webinars | `dashboardWebinars` |
| GET | `/metrics/webinars/{webinarId}` | Get webinar details | `dashboardWebinarDetail` |
| GET | `/metrics/webinars/{webinarId}/participants` | Get webinar participants | `dashboardWebinarParticipants` |
| GET | `/metrics/webinars/{webinarId}/participants/qos` | List webinar participant QoS | `dashboardWebinarParticipantsQOS` |
| GET | `/metrics/webinars/{webinarId}/participants/satisfaction` | Get post-webinar feedback | `participantWebinarFeedback` |
| GET | `/metrics/webinars/{webinarId}/participants/sharing` | Get webinar sharing/recording details | `dashboardWebinarParticipantShare` |
| GET | `/metrics/webinars/{webinarId}/participants/{participantId}/qos` | Get webinar participant QoS | `dashboardWebinarParticipantQOS` |
| GET | `/metrics/zoomrooms` | List Zoom Rooms | `dashboardZoomRooms` |
| GET | `/metrics/zoomrooms/issues` | Get top 25 issues of Zoom Rooms | `dashboardZoomRoomIssue` |
| GET | `/metrics/zoomrooms/{zoomroomId}` | Get Zoom Rooms details | `dashboardZoomRoom` |
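
List endpoints such as `dashboardMeetings` may return results across several pages. The sketch below assumes token-based pagination; the query parameters (`type`, `from`, `to`, `page_size`, `next_page_token`) and the `meetings` response key are assumptions to confirm on the operation page. The `fetch` callable is a hypothetical stand-in for an authenticated HTTP GET.

```python
from urllib.parse import urlencode

BASE_URL = "https://api.zoom.us/v2"


def iter_dashboard_meetings(fetch, date_from: str, date_to: str, page_size: int = 30):
    """Hypothetical helper: yield meetings from every page of /metrics/meetings."""
    token = ""
    while True:
        # Assumption: these parameter names match the operation's schema.
        query = {"type": "past", "from": date_from, "to": date_to, "page_size": page_size}
        if token:
            query["next_page_token"] = token
        page = fetch(f"{BASE_URL}/metrics/meetings?{urlencode(query)}")
        yield from page.get("meetings", [])
        token = page.get("next_page_token", "")
        if not token:  # An empty or absent token marks the last page.
            return


# Offline stand-in: two canned pages with made-up meeting IDs.
pages = iter([
    {"meetings": [{"id": 1}, {"id": 2}], "next_page_token": "TOKEN_2"},
    {"meetings": [{"id": 3}], "next_page_token": ""},
])
requested_urls = []


def fake_fetch(url: str) -> dict:
    requested_urls.append(url)
    return next(pages)


ids = [m["id"] for m in iter_dashboard_meetings(fake_fetch, "2024-01-01", "2024-01-31")]
print(ids)  # [1, 2, 3]
```

A generator lets callers stop early without requesting the remaining pages.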

### Data Requests

| Method | Endpoint | Summary | Operation ID |
|--------|----------|---------|-------------|
| GET | `/data_requests/files/{fileId}/url` | Get download link for data access request file | `DownloadfilesfromDataRequest` |
| GET | `/data_requests/requests` | List data request history | `GetDataRequestsHistory` |
| POST | `/data_requests/requests` | Create data (export/deletion) request | `CreateDataAccessRequest` |
| DELETE | `/data_requests/requests/{requestId}` | Cancel data deletion request | `CancelDataRequest` |
| GET | `/data_requests/requests/{requestId}` | List downloadable files for export data request | `GetDownloadableFilesforDataRequest` |

### Information Barriers

| Method | Endpoint | Summary | Operation ID |
|--------|----------|---------|-------------|
| GET | `/information_barriers/policies` | List Information Barrier policies | `InformationBarriersList` |
| POST | `/information_barriers/policies` | Create an Information Barrier policy | `InformationBarriersCreate` |
| DELETE | `/information_barriers/policies/{policyId}` | Remove an Information Barrier policy | `InformationBarriersDelete` |
| GET | `/information_barriers/policies/{policyId}` | Get an Information Barrier policy by ID | `InformationBarriersGet` |
| PATCH | `/information_barriers/policies/{policyId}` | Update an Information Barrier policy | `InformationBarriersUpdate` |
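
These five operations share one collection path and one item path, so they fit a small lookup table keyed by operation ID. In this sketch the `policy_request` helper, token, and policy ID are hypothetical, bearer authentication with JSON bodies is assumed, and requests are built but not sent.

```python
import json
from urllib.parse import quote
from urllib.request import Request

BASE_URL = "https://api.zoom.us/v2"
COLLECTION = "/information_barriers/policies"
ITEM = COLLECTION + "/{policyId}"

# Methods and paths copied from the table.
OPERATIONS = {
    "InformationBarriersList": ("GET", COLLECTION),
    "InformationBarriersCreate": ("POST", COLLECTION),
    "InformationBarriersDelete": ("DELETE", ITEM),
    "InformationBarriersGet": ("GET", ITEM),
    "InformationBarriersUpdate": ("PATCH", ITEM),
}


def policy_request(operation_id, token, policy_id=None, body=None):
    """Hypothetical helper: build a Request for one policy operation."""
    method, path = OPERATIONS[operation_id]
    if "{policyId}" in path:
        if policy_id is None:
            raise ValueError(f"{operation_id} requires a policy ID")
        path = path.replace("{policyId}", quote(policy_id, safe=""))
    headers = {"Authorization": f"Bearer {token}"}  # Assumption: bearer token.
    data = None
    if body is not None:  # Assumption: create and update take a JSON body.
        data = json.dumps(body).encode("utf-8")
        headers["Content-Type"] = "application/json"
    return Request(BASE_URL + path, data=data, method=method, headers=headers)


request = policy_request("InformationBarriersDelete", "ACCESS_TOKEN", "POLICY_ID")
```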

### Roles

| Method | Endpoint | Summary | Operation ID |
|--------|----------|---------|-------------|
| GET | `/roles` | List roles | `roles` |
| POST | `/roles` | Create a role | `createRole` |
| DELETE | `/roles/{roleId}` | Delete a role | `deleteRole` |
| GET | `/roles/{roleId}` | Get role information | `getRoleInformation` |
| PATCH | `/roles/{roleId}` | Update role information | `updateRole` |
| GET | `/roles/{roleId}/members` | List members in a role | `roleMembers` |
| POST | `/roles/{roleId}/members` | Assign a role | `AddRoleMembers` |
| DELETE | `/roles/{roleId}/members/{memberId}` | Unassign a role | `roleMemberDelete` |
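
Assignment posts to the members collection, while unassignment targets one member per call. The sketch below plans the calls needed to move a role from its current membership to a desired one. The `plan_role_sync` helper and IDs are hypothetical, and the plan records member IDs rather than request bodies.

```python
from urllib.parse import quote


def plan_role_sync(role_id: str, current: set, desired: set) -> list:
    """Hypothetical helper: return (method, path, member_id) tuples without sending them."""
    members_path = f"/roles/{quote(role_id, safe='')}/members"
    calls = []
    for member_id in sorted(desired - current):
        # AddRoleMembers posts to the members collection.
        calls.append(("POST", members_path, member_id))
    for member_id in sorted(current - desired):
        # roleMemberDelete takes a single member ID in the path.
        calls.append(("DELETE", f"{members_path}/{quote(member_id, safe='')}", member_id))
    return calls


# `current` would come from roleMembers; these IDs are placeholders.
plan = plan_role_sync("ROLE_ID", current={"u1", "u2"}, desired={"u2", "u3"})
for method, path, member_id in plan:
    print(method, path, member_id)
```

Returning a plan instead of sending requests makes a dry run possible before any role changes.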

### Survey Management

| Method | Endpoint | Summary | Operation ID |
|--------|----------|---------|-------------|
| GET | `/surveys` | Get surveys | `getAccountSurveys` |
| GET | `/surveys/{surveyId}` | Get survey info | `getSurveyInfo` |
| GET | `/surveys/{surveyId}/answers` | Get survey answers | `getSurveyAnswers` |
| GET | `/surveys/{surveyId}/instances` | Get survey instances | `getSurveyInstancesInfo` |
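
All survey operations are read-only, and three of them hang off the same `surveyId`. A short sketch of gathering those three responses for one survey; the `survey_bundle` helper and `get` callable are hypothetical, and pagination and query parameters are left out.

```python
from urllib.parse import quote

# Operation ID mapped to the path suffix after /surveys/{surveyId}.
SURVEY_SUFFIXES = {
    "getSurveyInfo": "",
    "getSurveyAnswers": "/answers",
    "getSurveyInstancesInfo": "/instances",
}


def survey_bundle(get, survey_id: str) -> dict:
    """Hypothetical helper: call `get` once per operation and key results by ID."""
    base = f"/surveys/{quote(survey_id, safe='')}"
    return {op: get(base + suffix) for op, suffix in SURVEY_SUFFIXES.items()}


# Offline stand-in: echo the path instead of making an authenticated request.
bundle = survey_bundle(lambda path: path, "SURVEY_ID")
print(bundle["getSurveyAnswers"])  # /surveys/SURVEY_ID/answers
```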
