# Zoom AI Companion API

Authoritative endpoint inventory for AI Companion. This file mirrors the official Zoom API Hub OpenAPI document for this product area.

## Canonical Source

- OpenAPI JSON: https://developers.zoom.us/api-hub/ai-companion/methods/endpoints.json
- Base URL: `https://api.zoom.us/v2`
- Authentication details: [authentication.md](authentication.md)

## Notes

- Endpoint methods and paths below are generated from the official Zoom API Hub `paths` object.
- Scopes are defined per operation and frequently use granular names. Check the operation's API Hub page for the exact scopes before implementing a call.
- Use this file for endpoint discovery and inventory. Use `../examples/` for orchestration patterns, not as the canonical source of path names.

## Coverage

| Metric | Value |
|--------|-------|
| Endpoint operations | 1 |
| Path templates | 1 |
| Tags | 1 |
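
These counts can be re-derived from the OpenAPI `paths` object to check whether this file has drifted from the canonical source. Below is a minimal sketch, assuming the JSON follows the standard OpenAPI layout (`paths` maps each path to its HTTP methods, and each operation carries `tags`, `summary`, and `operationId`). The helper names are hypothetical, and `SAMPLE_SPEC` is a hand-built stand-in using the values in this file, not an excerpt of the real document.

```python
import json
import urllib.request

SPEC_URL = "https://developers.zoom.us/api-hub/ai-companion/methods/endpoints.json"

# Keys of an OpenAPI path item that denote operations; others (e.g. "parameters") are skipped.
HTTP_METHODS = {"get", "put", "post", "delete", "options", "head", "patch", "trace"}


def fetch_spec(url=SPEC_URL):
    """Hypothetical helper: download and parse the OpenAPI JSON (needs network access)."""
    with urllib.request.urlopen(url, timeout=30) as response:
        return json.load(response)


def list_operations(spec):
    """Hypothetical helper: flatten `paths` into one row per operation."""
    rows = []
    for path, path_item in spec.get("paths", {}).items():
        for method, operation in path_item.items():
            if method not in HTTP_METHODS:
                continue
            rows.append({
                "method": method.upper(),
                "path": path,
                "summary": operation.get("summary", ""),
                "operation_id": operation.get("operationId", ""),
                "tags": operation.get("tags", []),
            })
    return rows


def coverage(spec):
    """Hypothetical helper: count operations, distinct paths, and distinct tags."""
    rows = list_operations(spec)
    return {
        "operations": len(rows),
        "paths": len({row["path"] for row in rows}),
        "tags": len({tag for row in rows for tag in row["tags"]}),
    }


# Assumption: a hand-built stand-in for the real spec, so the sketch runs offline.
SAMPLE_SPEC = {
    "paths": {
        "/aic/users/{userId}/conversation_archive": {
            "get": {
                "tags": ["Archive"],
                "summary": "Get AI Companion conversation archives",
                "operationId": "GetAICconversationarchives",
            }
        }
    }
}

print(coverage(SAMPLE_SPEC))  # {'operations': 1, 'paths': 1, 'tags': 1}
```

Calling `coverage(fetch_spec())` runs the same count against the live document; a result that differs from the table suggests the inventory needs regenerating.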

## Tag Index

| Tag | Operations |
|-----|------------|
| Archive | 1 |

## Endpoints by Tag

### Archive

| Method | Endpoint | Summary | Operation ID |
|--------|----------|---------|-------------|
| GET | `/aic/users/{userId}/conversation_archive` | Get AI Companion conversation archives | `GetAICconversationarchives` |
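
A call to this endpoint combines the base URL, the path template, and an access token. The following is a minimal sketch, assuming an OAuth bearer token with the required scopes (see [authentication.md](authentication.md)) and a JSON response body. The helper names, the user ID, and the token value are hypothetical. This file does not list query parameters or response fields, so the sketch passes through whatever parameters the caller supplies and returns the parsed body unchanged.

```python
import json
import urllib.parse
import urllib.request

BASE_URL = "https://api.zoom.us/v2"


def build_archive_request(user_id, access_token, params=None):
    """Hypothetical helper: build the GET request without sending it."""
    # Percent-encode the ID so characters such as "/" or "@" stay inside one path segment.
    encoded_id = urllib.parse.quote(user_id, safe="")
    url = f"{BASE_URL}/aic/users/{encoded_id}/conversation_archive"
    if params:
        # Assumption: valid parameter names come from the API Hub operation page.
        url += "?" + urllib.parse.urlencode(params)
    # Assumption: the token is sent as an OAuth bearer token.
    headers = {"Authorization": f"Bearer {access_token}"}
    return urllib.request.Request(url, headers=headers, method="GET")


def get_conversation_archive(user_id, access_token, params=None):
    """Hypothetical helper: send the request and parse the body (assumed to be JSON)."""
    request = build_archive_request(user_id, access_token, params)
    # urlopen raises urllib.error.HTTPError on 4xx and 5xx responses.
    with urllib.request.urlopen(request, timeout=30) as response:
        return json.load(response)


# Hypothetical placeholder values; no network call is made here.
example = build_archive_request("example-user-id", "example-token")
print(example.full_url)
# https://api.zoom.us/v2/aic/users/example-user-id/conversation_archive
```

Keeping request construction separate from sending lets the URL and headers be checked without credentials or network access.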
