# Zoom AI Services API

Authoritative endpoint inventory for AI Services / Scribe. This file mirrors the official Zoom API Hub OpenAPI document for this product area.

## Canonical Source

- OpenAPI JSON: https://developers.zoom.us/api-hub/ai-services/methods/endpoints.json
- Base URL: `https://api.zoom.us/v2`
- Product skill: [../../scribe/SKILL.md](../../scribe/SKILL.md)
- Authentication details: [authentication.md](authentication.md)

## Notes

- The current OpenAPI surface covers only Scribe: all six operations sit under the `Scribe` tag.
- Authentication uses a Build-platform JWT rather than the OAuth flows that most other REST API product areas use.
- Use this file for endpoint discovery and inventory. Use the `scribe` skill for workflow, webhook, and mode-selection guidance.
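
To make the JWT note concrete, here is a minimal sketch of signing a token with only the standard library. The HS256 algorithm, the `iss`/`iat`/`exp` claim set, the one-hour lifetime, and the `Bearer` header scheme are assumptions that this file does not confirm, so check them against [authentication.md](authentication.md). The helper names and credential values are hypothetical.

```python
import base64
import hashlib
import hmac
import json
import time
from typing import Optional


def _b64url(data: bytes) -> str:
    # JWT segments use URL-safe base64 with the "=" padding removed.
    return base64.urlsafe_b64encode(data).rstrip(b"=").decode("ascii")


def build_jwt(api_key: str, api_secret: str, ttl_seconds: int = 3600,
              now: Optional[int] = None) -> str:
    """Hypothetical helper: sign a compact JWT with HMAC-SHA256."""
    issued_at = int(time.time()) if now is None else now
    # Assumption: HS256 signing with the iss/iat/exp claims.
    header = {"alg": "HS256", "typ": "JWT"}
    claims = {"iss": api_key, "iat": issued_at, "exp": issued_at + ttl_seconds}
    signing_input = ".".join(
        _b64url(json.dumps(part, separators=(",", ":")).encode("utf-8"))
        for part in (header, claims)
    )
    # The signature covers the "<header>.<claims>" string.
    signature = hmac.new(
        api_secret.encode("utf-8"), signing_input.encode("ascii"), hashlib.sha256
    ).digest()
    return f"{signing_input}.{_b64url(signature)}"


# Placeholder credentials; load real values from a secret store.
token = build_jwt("example-key", "example-secret")
# Assumption: the token is sent with the Bearer scheme.
headers = {"Authorization": f"Bearer {token}"}
```

Sign tokens on the server so the secret never reaches a client. The optional `now` argument makes the output deterministic for tests.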

## Coverage

| Metric | Value |
|--------|-------|
| Endpoint operations | 6 |
| Path templates | 4 |
| Tags | 1 |

## Tag Index

| Tag | Operations |
|-----|------------|
| Scribe | 6 |
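
The coverage and tag counts can be recomputed to check whether this file has drifted from the canonical source. The following sketch assumes the canonical JSON uses the standard OpenAPI layout (`paths`, then lowercase HTTP methods, each with a `tags` list). The `coverage` helper is hypothetical, and `sample_spec` is a stripped-down stand-in built from this file's endpoint inventory, not the real document.

```python
from collections import Counter

# Keys of an OpenAPI path item that represent operations.
HTTP_METHODS = {"get", "put", "post", "delete", "options", "head", "patch", "trace"}


def coverage(spec: dict) -> dict:
    """Hypothetical helper: count operations, path templates, and tags."""
    paths = spec.get("paths", {})
    per_tag = Counter()
    operations = 0
    for path_item in paths.values():
        for method, operation in path_item.items():
            # Skip non-operation keys such as "parameters" or "summary".
            if method not in HTTP_METHODS:
                continue
            operations += 1
            per_tag.update(operation.get("tags", []))
    return {
        "operations": operations,
        "path_templates": len(paths),
        "tags": len(per_tag),
        "per_tag": dict(per_tag),
    }


# Assumption: minimal stand-in for the canonical OpenAPI JSON.
scribe = {"tags": ["Scribe"]}
sample_spec = {
    "paths": {
        "/aiservices/scribe/jobs": {"get": scribe, "post": scribe},
        "/aiservices/scribe/jobs/{jobId}": {"get": scribe, "delete": scribe},
        "/aiservices/scribe/jobs/{jobId}/files": {"get": scribe},
        "/aiservices/scribe/transcribe": {"post": scribe},
    }
}

print(coverage(sample_spec))
# {'operations': 6, 'path_templates': 4, 'tags': 1, 'per_tag': {'Scribe': 6}}
```

Operations outnumber path templates because two of the four paths each expose two HTTP methods.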

## Endpoints by Tag

### Scribe

| Method | Endpoint | Summary | Operation ID |
|--------|----------|---------|-------------|
| GET | `/aiservices/scribe/jobs` | List Batch Jobs | `listBatchJobs` |
| POST | `/aiservices/scribe/jobs` | Submit Batch Scribe Job | `submitBatchAsr` |
| GET | `/aiservices/scribe/jobs/{jobId}` | Get Batch Job Status | `getBatchJobStatus` |
| DELETE | `/aiservices/scribe/jobs/{jobId}` | Cancel Batch Job | `cancelBatchJob` |
| GET | `/aiservices/scribe/jobs/{jobId}/files` | List Batch Job Files | `listBatchJobFiles` |
| POST | `/aiservices/scribe/transcribe` | Scribe (Synchronous) | `createFastAsr` |
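
The table above can drive a small request builder keyed by operation ID. In this sketch, the base URL, methods, paths, and operation IDs come from this file. The `build_request` helper, the placeholder token and job ID, the `Bearer` scheme, and the JSON content type are assumptions. Request body schemas are not listed here, so take them from the OpenAPI JSON.

```python
import json
from typing import Optional
from urllib.parse import quote
from urllib.request import Request

BASE_URL = "https://api.zoom.us/v2"

# Operation ID -> (HTTP method, path template), copied from the table.
OPERATIONS = {
    "listBatchJobs": ("GET", "/aiservices/scribe/jobs"),
    "submitBatchAsr": ("POST", "/aiservices/scribe/jobs"),
    "getBatchJobStatus": ("GET", "/aiservices/scribe/jobs/{jobId}"),
    "cancelBatchJob": ("DELETE", "/aiservices/scribe/jobs/{jobId}"),
    "listBatchJobFiles": ("GET", "/aiservices/scribe/jobs/{jobId}/files"),
    "createFastAsr": ("POST", "/aiservices/scribe/transcribe"),
}


def build_request(operation_id: str, token: str,
                  body: Optional[dict] = None, **path_params: str) -> Request:
    """Hypothetical helper: build a request for an operation without sending it."""
    method, template = OPERATIONS[operation_id]
    # Percent-encode values so a "/" cannot add a path segment.
    encoded = {name: quote(value, safe="") for name, value in path_params.items()}
    # Raises KeyError when a required parameter such as jobId is missing.
    url = BASE_URL + template.format(**encoded)
    # Assumption: the JWT is sent with the Bearer scheme.
    headers = {"Authorization": f"Bearer {token}"}
    data = None
    if body is not None:
        # Assumption: the operation accepts a JSON body.
        data = json.dumps(body).encode("utf-8")
        headers["Content-Type"] = "application/json"
    return Request(url, data=data, headers=headers, method=method)


# Placeholder token and job ID.
request = build_request("getBatchJobStatus", "example-jwt", jobId="job-123")
print(request.get_method(), request.full_url)
# GET https://api.zoom.us/v2/aiservices/scribe/jobs/job-123
```

Pass the result to `urllib.request.urlopen` to send it. Keying on the operation ID avoids ambiguity where one path serves two methods, as with `getBatchJobStatus` and `cancelBatchJob`.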
