# Authentication Guide

Comprehensive guide to Zoom API authentication methods: OAuth 2.0, Server-to-Server OAuth, and JWT (legacy).

## Overview

Zoom APIs support multiple authentication methods depending on your use case:

| Method | Use Case | Token Lifetime |
|--------|----------|----------------|
| **User OAuth 2.0** | Act on behalf of users | 1 hour (refresh: 15 years) |
| **Server-to-Server OAuth** | Backend automation | 1 hour |
| **JWT (Deprecated)** | Legacy integrations | Custom |

## Server-to-Server OAuth (Recommended for Backend)

For backend services that don't need user interaction.

### Setup

1. Go to [Zoom App Marketplace](https://marketplace.zoom.us/)
2. Click **Develop** → **Build App**
3. Select **Server-to-Server OAuth**
4. Note your credentials:
   - Account ID
   - Client ID
   - Client Secret
5. Add the scopes your integration needs, then activate the app

### Get Access Token

```bash
curl -X POST "https://zoom.us/oauth/token" \
  -H "Authorization: Basic $(echo -n '{clientId}:{clientSecret}' | base64)" \
  -H "Content-Type: application/x-www-form-urlencoded" \
  -d "grant_type=account_credentials&account_id={accountId}"
```

### Response

```json
{
  "access_token": "eyJhbGciOiJIUzI1NiJ9...",
  "token_type": "bearer",
  "expires_in": 3600,
  "scope": "meeting:read meeting:write user:read"
}
```

### Code Example (Node.js)

```javascript
const axios = require('axios');

class ZoomAuth {
  constructor(accountId, clientId, clientSecret) {
    this.accountId = accountId;
    this.clientId = clientId;
    this.clientSecret = clientSecret;
    this.token = null;
    this.tokenExpiry = null;
  }

  async getAccessToken() {
    // Return the cached token if it is valid for at least another minute
    if (this.token && this.tokenExpiry > Date.now() + 60000) {
      return this.token;
    }

    const credentials = Buffer.from(
      `${this.clientId}:${this.clientSecret}`
    ).toString('base64');

    const response = await axios.post(
      'https://zoom.us/oauth/token',
      `grant_type=account_credentials&account_id=${this.accountId}`,
      {
        headers: {
          'Authorization': `Basic ${credentials}`,
          'Content-Type': 'application/x-www-form-urlencoded'
        }
      }
    );

    this.token = response.data.access_token;
    this.tokenExpiry = Date.now() + (response.data.expires_in * 1000);
    
    return this.token;
  }

  async apiRequest(method, endpoint, data = null) {
    const token = await this.getAccessToken();
    
    const config = {
      method,
      url: `https://api.zoom.us/v2${endpoint}`,
      headers: {
        'Authorization': `Bearer ${token}`,
        'Content-Type': 'application/json'
      }
    };

    if (data) {
      config.data = data;
    }

    return axios(config);
  }
}

// Usage
const zoom = new ZoomAuth(
  process.env.ZOOM_ACCOUNT_ID,
  process.env.ZOOM_CLIENT_ID,
  process.env.ZOOM_CLIENT_SECRET
);

const users = await zoom.apiRequest('GET', '/users');
```

## User OAuth 2.0 (For User Actions)

For applications that act on behalf of individual users.

### OAuth Flow

```
1. User clicks "Connect to Zoom"
       ↓
2. Redirect to Zoom authorization URL
       ↓
3. User grants permission
       ↓
4. Zoom redirects to your callback with code
       ↓
5. Exchange code for access token
       ↓
6. Use access token for API calls
       ↓
7. Refresh the access token when it expires
```

### Step 1: Create OAuth App

1. Go to [Zoom App Marketplace](https://marketplace.zoom.us/)
2. Click **Develop** → **Build App**
3. Select **OAuth**
4. Configure:
   - Redirect URI(s)
   - Required scopes
   - App information

### Step 2: Authorization URL

Redirect users to:

```
https://zoom.us/oauth/authorize?response_type=code&client_id={clientId}&redirect_uri={redirectUri}&state={state}
```

| Parameter | Description |
|-----------|-------------|
| `response_type` | Always `code` |
| `client_id` | Your OAuth app client ID |
| `redirect_uri` | Must match registered URI |
| `state` | Random string for CSRF protection |
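
The four parameters can be assembled as in this minimal sketch. `buildAuthorizationUrl` is a hypothetical helper name, and the client ID is a placeholder.

```javascript
const crypto = require('crypto');

// Hypothetical helper: returns the URL to redirect to and the state to remember
function buildAuthorizationUrl(clientId, redirectUri) {
  // 16 random bytes, hex-encoded into 32 characters
  const state = crypto.randomBytes(16).toString('hex');

  const url = new URL('https://zoom.us/oauth/authorize');
  // URLSearchParams percent-encodes reserved characters in each value
  url.search = new URLSearchParams({
    response_type: 'code',
    client_id: clientId,
    redirect_uri: redirectUri,
    state
  }).toString();

  return { url: url.toString(), state };
}

// Placeholder client ID
const auth = buildAuthorizationUrl('my-client-id', 'https://yourapp.com/callback');
```

Save `auth.state` server-side (for example, in the session) before redirecting, so the callback has a value to compare against.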

### Step 3: Handle Callback

After the user grants permission, Zoom redirects them to your callback URL with `code` and `state` query parameters:

```
https://yourapp.com/callback?code=AUTH_CODE&state=STATE
```
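
One way to validate the callback before using the code is sketched here. `parseCallback` is a hypothetical helper.

```javascript
// Hypothetical helper: returns the authorization code or throws
function parseCallback(callbackUrl, expectedState) {
  const params = new URL(callbackUrl).searchParams;

  // Reject when no state was saved or when the values differ
  if (!expectedState || params.get('state') !== expectedState) {
    throw new Error('Invalid state');
  }

  const code = params.get('code');
  if (!code) {
    throw new Error('Missing authorization code');
  }
  return code;
}

console.log(parseCallback('https://yourapp.com/callback?code=AUTH_CODE&state=STATE', 'STATE'));
// AUTH_CODE
```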

### Step 4: Exchange Code for Token

```bash
curl -X POST "https://zoom.us/oauth/token" \
  -H "Authorization: Basic $(echo -n '{clientId}:{clientSecret}' | base64)" \
  -H "Content-Type: application/x-www-form-urlencoded" \
  -d "grant_type=authorization_code&code={authCode}&redirect_uri={redirectUri}"
```
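
All three grant types in this guide share the same endpoint and headers and differ only in the form body, so a single builder can cover them. This is a minimal sketch; `buildTokenRequest` is a hypothetical helper and the credentials are placeholders.

```javascript
// Hypothetical helper: describes a token request without sending it
function buildTokenRequest(clientId, clientSecret, params) {
  const credentials = Buffer.from(`${clientId}:${clientSecret}`).toString('base64');

  return {
    url: 'https://zoom.us/oauth/token',
    options: {
      method: 'POST',
      headers: {
        'Authorization': `Basic ${credentials}`,
        'Content-Type': 'application/x-www-form-urlencoded'
      },
      // Form-encode the values so a redirect URI containing & or = survives intact
      body: new URLSearchParams(params).toString()
    }
  };
}

// Placeholder credentials and code
const tokenRequest = buildTokenRequest('my-client-id', 'my-client-secret', {
  grant_type: 'authorization_code',
  code: 'AUTH_CODE',
  redirect_uri: 'https://yourapp.com/callback'
});
```

On Node.js 18 or later, the result can be sent with `fetch(tokenRequest.url, tokenRequest.options)`.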

### Response

```json
{
  "access_token": "eyJhbGciOiJIUzI1NiJ9...",
  "token_type": "bearer",
  "refresh_token": "eyJhbGciOiJIUzI1NiJ9...",
  "expires_in": 3600,
  "scope": "meeting:read meeting:write user:read"
}
```

### Step 5: Refresh Token

```bash
curl -X POST "https://zoom.us/oauth/token" \
  -H "Authorization: Basic $(echo -n '{clientId}:{clientSecret}' | base64)" \
  -H "Content-Type: application/x-www-form-urlencoded" \
  -d "grant_type=refresh_token&refresh_token={refreshToken}"
```
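
Assuming each refresh returns a new refresh token and the previous one may stop working, two concurrent refreshes for the same user can race. A minimal sketch that shares one in-flight request per user follows; `createRefresher`, `requestRefresh`, and `saveTokens` are hypothetical names.

```javascript
// Hypothetical helper. Both arguments are supplied by your application:
//   requestRefresh(refreshToken) resolves to the parsed token response
//   saveTokens(userId, tokenResponse) persists it
function createRefresher(requestRefresh, saveTokens) {
  const inFlight = new Map(); // userId -> pending refresh promise

  return function refresh(userId, refreshToken) {
    if (!inFlight.has(userId)) {
      const pending = (async () => {
        const data = await requestRefresh(refreshToken);
        // Assumption: data.refresh_token replaces the old one, so save it first
        await saveTokens(userId, data);
        return data.access_token;
      })().finally(() => inFlight.delete(userId));

      inFlight.set(userId, pending);
    }
    // Concurrent callers for the same user receive the same promise
    return inFlight.get(userId);
  };
}
```

The map only coordinates callers within one process; a multi-instance deployment would need a shared lock instead.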

### Complete OAuth Example (Express.js)

```javascript
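const express = require('express');
const session = require('express-session');
const axios = require('axios');
const crypto = require('crypto');

const app = express();

// Session middleware provides req.session (SESSION_SECRET is an example variable name)
app.use(session({
  secret: process.env.SESSION_SECRET,
  resave: false,
  saveUninitialized: false
}));

// Assumed to be provided by your application:
// - req.user, set by your own login middleware
// - storeTokens() and getStoredTokens(), backed by your database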

const ZOOM_CLIENT_ID = process.env.ZOOM_CLIENT_ID;
const ZOOM_CLIENT_SECRET = process.env.ZOOM_CLIENT_SECRET;
const REDIRECT_URI = 'https://yourapp.com/auth/zoom/callback';

// Step 2: Initiate OAuth
app.get('/auth/zoom', (req, res) => {
  const state = crypto.randomBytes(16).toString('hex');
  req.session.oauthState = state;
  
  const authUrl = new URL('https://zoom.us/oauth/authorize');
  authUrl.searchParams.set('response_type', 'code');
  authUrl.searchParams.set('client_id', ZOOM_CLIENT_ID);
  authUrl.searchParams.set('redirect_uri', REDIRECT_URI);
  authUrl.searchParams.set('state', state);
  
  res.redirect(authUrl.toString());
});

// Step 3 & 4: Handle callback and exchange code
app.get('/auth/zoom/callback', async (req, res) => {
  const { code, state } = req.query;
  
  // Verify state
  if (state !== req.session.oauthState) {
    return res.status(400).send('Invalid state');
  }
  
  try {
    // Exchange code for token
    const credentials = Buffer.from(
      `${ZOOM_CLIENT_ID}:${ZOOM_CLIENT_SECRET}`
    ).toString('base64');
    
    const tokenResponse = await axios.post(
      'https://zoom.us/oauth/token',
      `grant_type=authorization_code&code=${code}&redirect_uri=${REDIRECT_URI}`,
      {
        headers: {
          'Authorization': `Basic ${credentials}`,
          'Content-Type': 'application/x-www-form-urlencoded'
        }
      }
    );
    
    const { access_token, refresh_token, expires_in } = tokenResponse.data;
    
    // Store tokens securely (database)
    await storeTokens(req.user.id, {
      accessToken: access_token,
      refreshToken: refresh_token,
      expiresAt: Date.now() + (expires_in * 1000)
    });
    
    res.redirect('/dashboard');
  } catch (error) {
    console.error('OAuth error:', error.response?.data);
    res.status(500).send('Authentication failed');
  }
});

// Helper: Get valid access token (refresh if needed)
async function getValidToken(userId) {
  const tokens = await getStoredTokens(userId);
  
  // Check if token is expired (with 1 min buffer)
  if (tokens.expiresAt < Date.now() + 60000) {
    const credentials = Buffer.from(
      `${ZOOM_CLIENT_ID}:${ZOOM_CLIENT_SECRET}`
    ).toString('base64');
    
    const response = await axios.post(
      'https://zoom.us/oauth/token',
      `grant_type=refresh_token&refresh_token=${tokens.refreshToken}`,
      {
        headers: {
          'Authorization': `Basic ${credentials}`,
          'Content-Type': 'application/x-www-form-urlencoded'
        }
      }
    );
    
    await storeTokens(userId, {
      accessToken: response.data.access_token,
      // Always keep the latest refresh token returned by Zoom
      refreshToken: response.data.refresh_token,
      expiresAt: Date.now() + (response.data.expires_in * 1000)
    });
    
    return response.data.access_token;
  }
  
  return tokens.accessToken;
}

// PORT is an example variable name
app.listen(process.env.PORT || 3000);
```
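
The example leaves `storeTokens` and `getStoredTokens` to your application. For local experiments, an in-memory stand-in like this sketch may be enough; the `Map` is a hypothetical substitute for a real database.

```javascript
// Hypothetical stand-in for a database: unencrypted and lost on restart
const tokenStore = new Map();

async function storeTokens(userId, tokens) {
  // Copy the object so later changes by the caller do not alter the store
  tokenStore.set(userId, { ...tokens });
}

async function getStoredTokens(userId) {
  const tokens = tokenStore.get(userId);
  if (!tokens) {
    throw new Error(`No Zoom tokens stored for user ${userId}`);
  }
  return { ...tokens };
}
```

Both functions are `async` so that a database-backed version can replace them without changing the callers.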

## Scopes

### Common Scopes

| Scope | Description |
|-------|-------------|
| `user:read` | Read user profile |
| `user:write` | Update user profile |
| `meeting:read` | Read meeting data |
| `meeting:write` | Create/update meetings |
| `recording:read` | Access recordings |
| `recording:write` | Manage recordings |
| `phone:read` | Read Zoom Phone data |
| `phone:write` | Manage Zoom Phone |

### Admin Scopes

| Scope | Description |
|-------|-------------|
| `user:read:admin` | Read all users |
| `user:write:admin` | Manage all users |
| `meeting:read:admin` | Read all meetings |
| `account:read:admin` | Read account settings |

### Scope Selection

Request only the scopes you need:
- More scopes = more friction at the consent screen
- Fewer scopes = better chance of approval
- Add scopes incrementally as features grow
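
When scopes are added over time, older tokens may lack them. The space-separated `scope` field in the token response can be checked before calling a newer feature, as in this sketch. `findMissingScopes` is a hypothetical helper that assumes exact string matching, with no scope implying another.

```javascript
// Hypothetical helper: lists required scopes absent from the granted string
function findMissingScopes(grantedScope, requiredScopes) {
  const granted = new Set(grantedScope.split(' ').filter(Boolean));
  // Assumption: exact match only, no scope hierarchy
  return requiredScopes.filter((scope) => !granted.has(scope));
}

const missing = findMissingScopes(
  'meeting:read meeting:write user:read',
  ['meeting:read', 'recording:read']
);
console.log(missing); // [ 'recording:read' ]
```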

## Token Storage Best Practices

```javascript
// DO: Encrypt tokens at rest (encrypt() and db are placeholders for your own code)
const encryptedToken = encrypt(accessToken, encryptionKey);
await db.tokens.save({ userId, encryptedToken });

// DO: Use secure, httpOnly cookies for web apps
res.cookie('zoom_token', accessToken, {
  httpOnly: true,
  secure: true,
  sameSite: 'strict',
  maxAge: 3600000
});

// DON'T: Store tokens in localStorage
localStorage.setItem('zoom_token', token); // BAD

// DON'T: Log tokens
console.log('Token:', accessToken); // BAD
```
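
One possible shape for the `encrypt` helper is sketched here using AES-256-GCM from Node's built-in `crypto` module. The cipher choice, the output layout, and the matching `decrypt` function are assumptions, not Zoom requirements.

```javascript
const crypto = require('crypto');

// Assumption: key is a 32-byte Buffer; output is base64(iv | authTag | ciphertext)
function encrypt(plaintext, key) {
  const iv = crypto.randomBytes(12); // Fresh IV for every encryption
  const cipher = crypto.createCipheriv('aes-256-gcm', key, iv);
  const ciphertext = Buffer.concat([cipher.update(plaintext, 'utf8'), cipher.final()]);
  return Buffer.concat([iv, cipher.getAuthTag(), ciphertext]).toString('base64');
}

// Hypothetical counterpart: throws if the data was altered or the key is wrong
function decrypt(encoded, key) {
  const data = Buffer.from(encoded, 'base64');
  const decipher = crypto.createDecipheriv('aes-256-gcm', key, data.subarray(0, 12));
  decipher.setAuthTag(data.subarray(12, 28)); // 16-byte authentication tag
  return Buffer.concat([decipher.update(data.subarray(28)), decipher.final()]).toString('utf8');
}

// Demo key only; load a persistent key from a secret manager in production
const demoKey = crypto.randomBytes(32);
console.log(decrypt(encrypt('example-token', demoKey), demoKey)); // example-token
```

Keep the key outside the database that holds the encrypted tokens, so a database leak alone does not expose them.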

## Error Handling

### Common OAuth Errors

| Error | Cause | Solution |
|-------|-------|----------|
| `invalid_grant` | Expired, used, or revoked code or refresh token | Restart OAuth flow |
| `invalid_client` | Wrong credentials | Check client ID/secret |
| `invalid_scope` | Unauthorized scope | Request only approved scopes |
| `access_denied` | User denied permission | Explain why access is needed and let the user retry |
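
The table separates errors the user can resolve from errors that need a configuration fix. A minimal sketch of that mapping follows; `classifyOAuthError` and the action names it returns are hypothetical.

```javascript
// Hypothetical helper: maps an OAuth error code to an application-level action
function classifyOAuthError(errorCode) {
  switch (errorCode) {
    case 'invalid_grant':
      return 'reauthorize'; // Send the user through the OAuth flow again
    case 'invalid_client':
    case 'invalid_scope':
      return 'fix_configuration'; // Repeating the same request will not help
    case 'access_denied':
      return 'inform_user'; // The user declined; offer another attempt
    default:
      return 'unknown'; // Surface unexpected codes instead of hiding them
  }
}

console.log(classifyOAuthError('invalid_grant')); // reauthorize
```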

### Token Refresh Errors

```javascript
try {
  const newToken = await refreshToken(refreshToken);
} catch (error) {
  if (error.response?.data?.error === 'invalid_grant') {
    // Refresh token expired or revoked
    // User needs to re-authorize
    redirectToOAuth();
  }
}
```

## Webhook Verification

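To confirm that a webhook came from Zoom, recompute the HMAC-SHA256 signature with your webhook secret and compare it with the `x-zm-signature` header: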

```javascript
const crypto = require('crypto');

function verifyWebhook(req, secret) {
  const message = `v0:${req.headers['x-zm-request-timestamp']}:${JSON.stringify(req.body)}`;
  const signature = crypto
    .createHmac('sha256', secret)
    .update(message)
    .digest('hex');
  
  const expected = `v0=${signature}`;
  return req.headers['x-zm-signature'] === expected;
}

app.post('/webhooks/zoom', (req, res) => {
  if (!verifyWebhook(req, process.env.ZOOM_WEBHOOK_SECRET)) {
    return res.status(401).send('Invalid signature');
  }
  
  // Process webhook
  const event = req.body;
  // ...
});
```
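
A valid signature does not stop a captured request from being resent, but because the timestamp is part of the signed message, its age can be checked too. This sketch assumes `x-zm-request-timestamp` holds Unix seconds; `isFreshTimestamp` and the five-minute window are hypothetical choices.

```javascript
// Hypothetical helper: true when the timestamp is within maxAgeSeconds of now
function isFreshTimestamp(timestamp, nowMs = Date.now(), maxAgeSeconds = 300) {
  // Assumption: the header value is Unix time in seconds
  const sentAt = Number(timestamp);
  if (!Number.isFinite(sentAt)) {
    return false; // Missing or malformed header
  }
  // Math.abs also rejects timestamps too far in the future
  return Math.abs(nowMs / 1000 - sentAt) <= maxAgeSeconds;
}

console.log(isFreshTimestamp('1000', 1060 * 1000)); // true
console.log(isFreshTimestamp('1000', 2000 * 1000)); // false
```

Use this check in addition to signature verification, never in place of it.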

## Migration from JWT (Deprecated)

JWT apps are deprecated. Migrate to Server-to-Server OAuth:

1. Create new Server-to-Server OAuth app
2. Request same scopes
3. Update code to use OAuth token endpoint
4. Test thoroughly
5. Delete JWT app

```javascript
// OLD (JWT - Deprecated)
// const token = jwt.sign(payload, apiSecret);

// NEW (Server-to-Server OAuth)
// getServerToServerToken() is a placeholder for the account_credentials request
const token = await getServerToServerToken();
```
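
A minimal sketch of what `getServerToServerToken` might look like, assuming Node.js 18 or later for the global `fetch`. The `env` and `fetchFn` parameters are hypothetical additions that make the function easy to stub in tests.

```javascript
// Hypothetical implementation: requests a new token on every call (no caching)
async function getServerToServerToken(env = process.env, fetchFn = fetch) {
  const credentials = Buffer.from(
    `${env.ZOOM_CLIENT_ID}:${env.ZOOM_CLIENT_SECRET}`
  ).toString('base64');

  const response = await fetchFn('https://zoom.us/oauth/token', {
    method: 'POST',
    headers: {
      'Authorization': `Basic ${credentials}`,
      'Content-Type': 'application/x-www-form-urlencoded'
    },
    body: new URLSearchParams({
      grant_type: 'account_credentials',
      account_id: env.ZOOM_ACCOUNT_ID
    }).toString()
  });

  // fetch does not reject on HTTP error statuses, so check explicitly
  if (!response.ok) {
    throw new Error(`Token request failed with status ${response.status}`);
  }

  const data = await response.json();
  return data.access_token;
}
```

Unlike a locally signed JWT, this token requires a network call, so cache it until shortly before it expires, as the `ZoomAuth` class does.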

## Resources

- **OAuth Guide**: https://developers.zoom.us/docs/integrations/oauth/
- **Server-to-Server OAuth**: https://developers.zoom.us/docs/internal-apps/s2s-oauth/
- **Scopes Reference**: https://developers.zoom.us/docs/integrations/oauth-scopes/
- **Migration Guide**: https://developers.zoom.us/docs/internal-apps/jwt-app-migration/
