# Zoom Auto Dialer API

Authoritative endpoint inventory for Auto Dialer. This file mirrors the official Zoom API Hub OpenAPI document for this product area.

## Canonical Source

- OpenAPI JSON: https://developers.zoom.us/api-hub/auto-dialer/methods/endpoints.json
- Base URL: `https://api.zoom.us/v2`
- Authentication details: [authentication.md](authentication.md)
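
Every endpoint path in this file is relative to the base URL. A minimal sketch of joining the two, assuming an OAuth access token sent as a `Bearer` header (confirm against [authentication.md](authentication.md)). The `build_request` helper and the token value are hypothetical, and the request is built but not sent.

```python
from urllib.request import Request

BASE_URL = "https://api.zoom.us/v2"


def build_request(method: str, path: str, access_token: str) -> Request:
    """Hypothetical helper: build (but do not send) an authenticated request."""
    # Assumption: the token is an OAuth access token passed as a Bearer header.
    headers = {"Authorization": f"Bearer {access_token}"}
    # Paths start with "/", so plain concatenation keeps the "/v2" prefix.
    return Request(BASE_URL + path, headers=headers, method=method)


# "EXAMPLE_TOKEN" is a placeholder, not a real credential.
req = build_request("GET", "/dialer/call-lists", "EXAMPLE_TOKEN")
print(req.get_method(), req.full_url)
```

Concatenation is deliberate: `urllib.parse.urljoin` treats a leading `/` as an absolute path and would drop the `/v2` segment.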

## Notes

- Endpoint methods and paths below are generated from the official Zoom API Hub `paths` object.
- Scopes are defined per operation and are often granular. Check the API Hub operation page for the exact scopes before implementing a call.
- Use this file for endpoint discovery and inventory. Use `../examples/` for orchestration patterns, not as the canonical source of path names.
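
A minimal sketch of how a `paths` object can be flattened into inventory rows, assuming the JSON follows the standard OpenAPI layout (`paths`, then HTTP method, then `summary` and `operationId`). The `list_operations` helper is hypothetical, and `sample_spec` is a hand-written excerpt based on this file's tables, not the real document.

```python
# HTTP method keys allowed on an OpenAPI path item.
HTTP_METHODS = {"get", "put", "post", "delete", "options", "head", "patch", "trace"}


def list_operations(spec: dict) -> list:
    """Hypothetical helper: return (method, path, summary, operationId) rows."""
    rows = []
    for path, item in spec["paths"].items():
        for key, operation in item.items():
            # Skip non-operation keys such as a shared "parameters" list.
            if key not in HTTP_METHODS:
                continue
            rows.append((
                key.upper(),
                path,
                operation.get("summary", ""),
                operation.get("operationId", ""),
            ))
    # Order by path, then by method.
    return sorted(rows, key=lambda row: (row[1], row[0]))


# Assumption: hand-written excerpt in standard OpenAPI shape.
sample_spec = {
    "paths": {
        "/dialer/call-lists": {
            "parameters": [],
            "post": {"summary": "Create Call List", "operationId": "CreateCallList"},
            "get": {"summary": "List Call Lists", "operationId": "ListCallLists"},
        }
    }
}

rows = list_operations(sample_spec)
for row in rows:
    print(" | ".join(row))
```

Running the same function on the downloaded OpenAPI JSON is one way to check whether this file has drifted from the canonical source.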

## Coverage

| Metric | Value |
|--------|-------|
| Endpoint operations | 14 |
| Path templates | 8 |
| Tags | 3 |

## Tag Index

| Tag | Operations |
|-----|------------|
| Call History & Reporting | 2 |
| Call List Management | 5 |
| Prospect Management | 7 |
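
Operations outnumber path templates because one path can accept several methods. A minimal sketch of recomputing these counts, assuming a standard OpenAPI `paths` object whose operations carry a `tags` list. The `coverage` helper is hypothetical, and the sample reproduces only the Call List Management endpoints.

```python
from collections import Counter

HTTP_METHODS = {"get", "put", "post", "delete", "options", "head", "patch", "trace"}


def coverage(paths: dict) -> dict:
    """Hypothetical helper: count operations, path templates, and operations per tag."""
    operations = 0
    per_tag = Counter()
    for item in paths.values():
        for key, operation in item.items():
            if key in HTTP_METHODS:
                operations += 1
                # An operation with several tags is counted once under each tag.
                per_tag.update(operation.get("tags", []))
    return {
        "operations": operations,
        "path_templates": len(paths),
        "tags": dict(per_tag),
    }


# Assumption: hand-written excerpt covering one tag only.
tagged = {"tags": ["Call List Management"]}
sample_paths = {
    "/dialer/call-lists": {"get": tagged, "post": tagged},
    "/dialer/call-lists/{callListId}": {"delete": tagged, "get": tagged, "patch": tagged},
}

result = coverage(sample_paths)
print(result)
```

The per-tag counts in the table sum to the total operation count (2 + 5 + 7 = 14).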

## Endpoints by Tag

### Call History & Reporting

| Method | Endpoint | Summary | Operation ID |
|--------|----------|---------|-------------|
| GET | `/dialer/call-histories/{callHistoryId}` | Get Call History by ID | `GetCallDetailsbyCallID` |
| GET | `/dialer/call-history` | Get Call History | `GetCallHistory` |
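
The two paths use different segments: `call-histories` for a single record and `call-history` when no ID is given. A minimal sketch that keeps them apart, assuming IDs should be percent-encoded before being placed in the path. The `call_history_url` helper and the sample ID are hypothetical.

```python
from typing import Optional
from urllib.parse import quote

BASE_URL = "https://api.zoom.us/v2"


def call_history_url(call_history_id: Optional[str] = None) -> str:
    """Hypothetical helper: pick the URL for GetCallHistory or GetCallDetailsbyCallID."""
    if call_history_id is None:
        # No ID: singular segment.
        return f"{BASE_URL}/dialer/call-history"
    # Assumption: reserved characters in the ID are escaped; safe="" also escapes "/".
    encoded_id = quote(call_history_id, safe="")
    # With an ID: plural segment.
    return f"{BASE_URL}/dialer/call-histories/{encoded_id}"


history_url = call_history_url()
record_url = call_history_url("example/id")  # placeholder ID
print(history_url)
print(record_url)
```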

### Call List Management

| Method | Endpoint | Summary | Operation ID |
|--------|----------|---------|-------------|
| GET | `/dialer/call-lists` | List Call Lists | `ListCallLists` |
| POST | `/dialer/call-lists` | Create Call List | `CreateCallList` |
| DELETE | `/dialer/call-lists/{callListId}` | Delete Call List | `DeleteCallList` |
| GET | `/dialer/call-lists/{callListId}` | Get Call List by ID | `GetCallListbyID` |
| PATCH | `/dialer/call-lists/{callListId}` | Update Call List | `UpdateCallList` |
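
The collection path accepts GET and POST, while the item path accepts GET, PATCH, and DELETE. A minimal sketch that enforces this split when building requests, assuming JSON bodies and a `Bearer` token. The `call_list_request` helper and the sample values are hypothetical; check the API Hub operation page for the real request schema.

```python
import json
from typing import Optional
from urllib.parse import quote
from urllib.request import Request

BASE_URL = "https://api.zoom.us/v2"
COLLECTION_METHODS = {"GET", "POST"}
ITEM_METHODS = {"GET", "PATCH", "DELETE"}


def call_list_request(
    method: str,
    token: str,
    call_list_id: Optional[str] = None,
    body: Optional[dict] = None,
) -> Request:
    """Hypothetical helper: build (but do not send) a call list request."""
    url = f"{BASE_URL}/dialer/call-lists"
    allowed = COLLECTION_METHODS
    if call_list_id is not None:
        url += "/" + quote(call_list_id, safe="")
        allowed = ITEM_METHODS
    # Reject method and path combinations that are not in the table.
    if method not in allowed:
        raise ValueError(f"{method} is not listed for {url}")

    # Assumption: Bearer authentication and JSON request bodies.
    headers = {"Authorization": f"Bearer {token}"}
    data = None
    if body is not None:
        data = json.dumps(body).encode("utf-8")
        headers["Content-Type"] = "application/json"
    return Request(url, data=data, headers=headers, method=method)


# The token and ID below are placeholders.
listing = call_list_request("GET", "EXAMPLE_TOKEN")
remove = call_list_request("DELETE", "EXAMPLE_TOKEN", call_list_id="list123")
print(listing.get_method(), listing.full_url)
print(remove.get_method(), remove.full_url)
```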

### Prospect Management

| Method | Endpoint | Summary | Operation ID |
|--------|----------|---------|-------------|
| GET | `/dialer/call-lists/{callListId}/prospects` | List All Prospects in Call List | `ListAllProspectsInCallList` |
| PATCH | `/dialer/call-lists/{callListId}/prospects` | Update Prospects batch | `UpdateProspects` |
| POST | `/dialer/call-lists/{callListId}/prospects` | Create Prospect | `CreateProspect` |
| POST | `/dialer/call-lists/{callListId}/prospects/batch` | Create Prospects batch | `CreateProspects` |
| DELETE | `/dialer/call-lists/{callListId}/prospects/{prospectId}` | Delete Prospect | `DeleteProspect` |
| PATCH | `/dialer/call-lists/{callListId}/prospects/{prospectId}` | Update Prospect | `UpdateProspect` |
| GET | `/dialer/prospects/{prospectId}` | Get Prospect by ID | `GetProspectbyID` |
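
These paths are not uniform: batch create uses a `/batch` suffix, batch update is a PATCH on the collection path, and fetching one prospect needs no `callListId`. A minimal sketch that looks routes up by operation ID instead of deriving them. The routes are copied from the table; the `resolve` helper, the percent-encoding of IDs, and the sample IDs are assumptions.

```python
from urllib.parse import quote

_PROSPECTS = "/dialer/call-lists/{callListId}/prospects"

# Operation ID -> (HTTP method, path template), copied from the table.
PROSPECT_ROUTES = {
    "ListAllProspectsInCallList": ("GET", _PROSPECTS),
    "UpdateProspects": ("PATCH", _PROSPECTS),
    "CreateProspect": ("POST", _PROSPECTS),
    "CreateProspects": ("POST", _PROSPECTS + "/batch"),
    "DeleteProspect": ("DELETE", _PROSPECTS + "/{prospectId}"),
    "UpdateProspect": ("PATCH", _PROSPECTS + "/{prospectId}"),
    "GetProspectbyID": ("GET", "/dialer/prospects/{prospectId}"),
}


def resolve(operation_id: str, **params: str) -> tuple:
    """Hypothetical helper: return (method, path) with path parameters filled in."""
    method, template = PROSPECT_ROUTES[operation_id]
    # Assumption: IDs are percent-encoded before substitution.
    encoded = {name: quote(value, safe="") for name, value in params.items()}
    # str.format raises KeyError if a required path parameter is missing.
    return method, template.format(**encoded)


# "list123" and "p456" are placeholder IDs.
batch_create = resolve("CreateProspects", callListId="list123")
get_one = resolve("GetProspectbyID", prospectId="p456")
print(batch_create)
print(get_one)
```

The single and batch operation IDs differ only by a trailing `s` (`CreateProspect` and `CreateProspects`), so an explicit lookup table makes a mix-up easier to spot in review.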
