# Zoom Calendar API

Authoritative endpoint inventory for Calendar. This file mirrors the official Zoom API Hub OpenAPI document for this product area.

## Canonical Source

- OpenAPI JSON: https://developers.zoom.us/api-hub/calendar/methods/endpoints.json
- Base URL: `https://api.zoom.us/v2`
- Authentication details: [authentication.md](authentication.md)
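
Every path in this file is a template relative to the base URL. The following is a minimal sketch of turning a template into a request, assuming an OAuth access token sent as a bearer header (confirm against [authentication.md](authentication.md)). The `build_request` helper, the token, and the calendar ID are hypothetical, and the request is built but not sent.

```python
from urllib.parse import quote
from urllib.request import Request

BASE_URL = "https://api.zoom.us/v2"


def build_request(method, template, token, **params):
    """Hypothetical helper: fill a path template and attach auth."""
    # Percent-encode each value so characters like "@" or "/" stay inside one path segment.
    encoded = {name: quote(value, safe="") for name, value in params.items()}
    url = BASE_URL + template.format(**encoded)
    # Assumption: bearer-token auth; see authentication.md.
    return Request(url, method=method, headers={"Authorization": f"Bearer {token}"})


# Hypothetical token and calendar ID.
req = build_request("GET", "/calendars/{calId}", "EXAMPLE_TOKEN", calId="team@example.com")
print(req.get_method(), req.full_url)
# GET https://api.zoom.us/v2/calendars/team%40example.com
```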

## Notes

- Endpoint methods and paths below are generated from the official Zoom API Hub `paths` object.
- Scopes are defined per operation and are often granular. Check the API Hub operation page for the exact scopes before implementing a call.
- Use this file for endpoint discovery and inventory. Use `../examples/` for orchestration patterns, not as the canonical source of path names.

## Coverage

| Metric | Value |
|--------|-------|
| Endpoint operations | 28 |
| Path templates | 16 |
| Tags | 7 |

## Tag Index

| Tag | Operations |
|-----|------------|
| acl | 5 |
| calendar list | 5 |
| calendars | 4 |
| colors | 1 |
| events | 9 |
| freebusy | 1 |
| settings | 3 |
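
The coverage and tag counts can be rechecked against the OpenAPI JSON. This sketch assumes the standard OpenAPI layout (a `paths` object keyed by template, then by lowercase HTTP method, with a `tags` list per operation). The `summarize` function is hypothetical, and the sample is a hand-written subset of the inventory, not the real document.

```python
from collections import Counter

# Path items may also hold non-operation keys such as "parameters"; count only these.
HTTP_METHODS = {"get", "put", "post", "delete", "options", "head", "patch", "trace"}


def summarize(spec):
    """Hypothetical helper: count operations, path templates, and operations per tag."""
    operations = 0
    tags = Counter()
    for path_item in spec["paths"].values():
        for key, operation in path_item.items():
            if key not in HTTP_METHODS:
                continue
            operations += 1
            tags.update(operation.get("tags", []))
    return {"operations": operations, "paths": len(spec["paths"]), "tags": dict(tags)}


# Assumption: illustrative subset in standard OpenAPI shape.
sample = {
    "paths": {
        "/calendars/colors": {"get": {"tags": ["colors"]}},
        "/calendars/{calId}/acl": {
            "parameters": [],
            "get": {"tags": ["acl"]},
            "post": {"tags": ["acl"]},
        },
    }
}
print(summarize(sample))
# {'operations': 3, 'paths': 2, 'tags': {'colors': 1, 'acl': 2}}
```

Operations outnumber path templates because one template can serve several methods.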

## Endpoints by Tag

### acl

| Method | Endpoint | Summary | Operation ID |
|--------|----------|---------|-------------|
| GET | `/calendars/{calId}/acl` | List ACL rules of the specified calendar | `Listacl` |
| POST | `/calendars/{calId}/acl` | Create a new ACL rule | `Insertacl` |
| DELETE | `/calendars/{calId}/acl/{aclId}` | Delete an existing ACL rule | `Deleteacl` |
| GET | `/calendars/{calId}/acl/{aclId}` | Get the specified ACL rule | `Getacl` |
| PATCH | `/calendars/{calId}/acl/{aclId}` | Update the specified ACL rule | `Patchacl` |
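
The ACL operations split into a collection path (list, create) and an item path (get, update, delete). One way to avoid mixing them up is to key method and template by operation ID. In this sketch the methods, paths, and operation IDs come from the table; the `resolve` helper and the ID values are hypothetical.

```python
from urllib.parse import quote

# Operation ID -> (method, path template), copied from the acl table.
ACL_OPERATIONS = {
    "Listacl": ("GET", "/calendars/{calId}/acl"),
    "Insertacl": ("POST", "/calendars/{calId}/acl"),
    "Deleteacl": ("DELETE", "/calendars/{calId}/acl/{aclId}"),
    "Getacl": ("GET", "/calendars/{calId}/acl/{aclId}"),
    "Patchacl": ("PATCH", "/calendars/{calId}/acl/{aclId}"),
}


def resolve(operation_id, **params):
    """Hypothetical helper: return (method, path); raises KeyError if a parameter is missing."""
    method, template = ACL_OPERATIONS[operation_id]
    encoded = {name: quote(value, safe="") for name, value in params.items()}
    return method, template.format(**encoded)


# Hypothetical calendar and rule IDs.
print(resolve("Listacl", calId="cal123"))
# ('GET', '/calendars/cal123/acl')
print(resolve("Deleteacl", calId="cal123", aclId="rule456"))
# ('DELETE', '/calendars/cal123/acl/rule456')
```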

### calendar list

| Method | Endpoint | Summary | Operation ID |
|--------|----------|---------|-------------|
| GET | `/calendars/users/{userIdentifier}/calendarList` | List the calendars in the user's own calendarList | `ListcalendarList` |
| POST | `/calendars/users/{userIdentifier}/calendarList` | Insert an existing calendar into the user's own calendarList | `InsertcalendarList` |
| DELETE | `/calendars/users/{userIdentifier}/calendarList/{calendarId}` | Delete an existing calendar from the user's own calendarList | `DeletecalendarList` |
| GET | `/calendars/users/{userIdentifier}/calendarList/{calendarId}` | Get a specified calendar from the user's own calendarList | `GetcalendarList` |
| PATCH | `/calendars/users/{userIdentifier}/calendarList/{calendarId}` | Update an existing calendar in the user's own calendarList | `PatchcalendarList` |
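
Going by the summaries, `DeletecalendarList` removes a calendar from one user's calendarList, while `Deletecalendar` (under `calendars`) deletes the calendar itself. The sketch below makes that choice explicit. The `removal_target` helper, its `delete_calendar` flag, and the IDs are hypothetical.

```python
from urllib.parse import quote


def removal_target(user_identifier, calendar_id, delete_calendar=False):
    """Hypothetical helper: return the (method, path) for the intended removal."""
    cal = quote(calendar_id, safe="")
    if delete_calendar:
        # Deletecalendar: deletes the calendar itself.
        return "DELETE", f"/calendars/{cal}"
    # DeletecalendarList: removes the entry from this user's calendarList.
    user = quote(user_identifier, safe="")
    return "DELETE", f"/calendars/users/{user}/calendarList/{cal}"


# Hypothetical user and calendar IDs.
print(removal_target("user789", "cal123"))
# ('DELETE', '/calendars/users/user789/calendarList/cal123')
```

Defaulting to the calendarList path means the more destructive call must be requested by name.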

### calendars

| Method | Endpoint | Summary | Operation ID |
|--------|----------|---------|-------------|
| POST | `/calendars` | Create a new secondary calendar | `Insertcalendar` |
| DELETE | `/calendars/{calId}` | Delete a calendar owned by a user | `Deletecalendar` |
| GET | `/calendars/{calId}` | Get the specified calendar | `Getcalendar` |
| PATCH | `/calendars/{calId}` | Update the specified calendar | `Patchcalendar` |

### colors

| Method | Endpoint | Summary | Operation ID |
|--------|----------|---------|-------------|
| GET | `/calendars/colors` | Get the color definitions for calendars and events | `Getcolor` |
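
`/calendars/colors` has the same shape as `/calendars/{calId}`, so tooling that maps URLs back to templates (mocks, log analysis) can misread `colors` as a calendar ID. OpenAPI matches concrete paths before templated ones; this sketch approximates that rule by trying templates with fewer placeholders first. The `match_template` helper is hypothetical.

```python
import re

# A subset of the inventory where literal and templated paths overlap.
TEMPLATES = ["/calendars/{calId}", "/calendars/colors", "/calendars/freeBusy"]


def match_template(path, templates=TEMPLATES):
    """Hypothetical helper: return the first matching template, or None."""
    # Fewer placeholders first, so fully literal paths win.
    for template in sorted(templates, key=lambda t: t.count("{")):
        # Each placeholder matches exactly one non-empty path segment.
        pattern = re.sub(r"\{[^/]+\}", "[^/]+", template)
        if re.fullmatch(pattern, path):
            return template
    return None


print(match_template("/calendars/colors"))  # /calendars/colors
print(match_template("/calendars/cal123"))  # /calendars/{calId}
```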

### events

| Method | Endpoint | Summary | Operation ID |
|--------|----------|---------|-------------|
| GET | `/calendars/{calId}/events` | List events on the specified calendar | `Listevent` |
| POST | `/calendars/{calId}/events` | Insert a new event into the specified calendar | `Insertevent` |
| POST | `/calendars/{calId}/events/import` | Import an event into the specified calendar | `Importevent` |
| POST | `/calendars/{calId}/events/quickAdd` | Quick-add an event to the specified calendar | `Quickaddevent` |
| DELETE | `/calendars/{calId}/events/{eventId}` | Delete an existing event from the specified calendar | `Deleteevent` |
| GET | `/calendars/{calId}/events/{eventId}` | Get the specified event on the specified calendar | `Getevent` |
| PATCH | `/calendars/{calId}/events/{eventId}` | Update the specified event on the specified calendar | `Patchevent` |
| GET | `/calendars/{calId}/events/{eventId}/instances` | List all instances of the specified recurring event | `Instanceevent` |
| POST | `/calendars/{calId}/events/{eventId}/move` | Move the specified event from a calendar to another specified calendar | `Moveevent` |
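
A minimal sketch of preparing an `Insertevent` call. The method and path come from the table. The `insert_event_request` helper is hypothetical; take the body schema from the API Hub operation page. The request is built but not sent.

```python
import json
from urllib.parse import quote
from urllib.request import Request

BASE_URL = "https://api.zoom.us/v2"


def insert_event_request(token, cal_id, body):
    """Hypothetical helper: build POST /calendars/{calId}/events."""
    return Request(
        f"{BASE_URL}/calendars/{quote(cal_id, safe='')}/events",
        data=json.dumps(body).encode("utf-8"),
        method="POST",
        # Bearer auth and a JSON payload.
        headers={"Authorization": f"Bearer {token}", "Content-Type": "application/json"},
    )


# Hypothetical token and calendar ID; fill in the body from the API Hub schema.
body = {}
req = insert_event_request("EXAMPLE_TOKEN", "cal123", body)
print(req.get_method(), req.full_url)
# POST https://api.zoom.us/v2/calendars/cal123/events
```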

### freebusy

| Method | Endpoint | Summary | Operation ID |
|--------|----------|---------|-------------|
| POST | `/calendars/freeBusy` | Query freebusy information for a set of calendars | `Queryfreebusy` |
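
Because the query covers a set of calendars, busy periods from different calendars may overlap. This sketch assumes the response has already been parsed into `(start, end)` pairs (the response schema is not listed here) and sweeps them in order to find the shared free time. The `free_slots` helper and the sample times are hypothetical.

```python
from datetime import datetime


def free_slots(window_start, window_end, busy):
    """Hypothetical helper: return the gaps in the window not covered by any busy interval."""
    free = []
    cursor = window_start  # everything before cursor has been processed
    for start, end in sorted(busy):
        if start >= window_end:
            break  # remaining intervals begin after the window closes
        if start > cursor:
            free.append((cursor, start))
        cursor = max(cursor, end)  # max() absorbs overlapping intervals
    if cursor < window_end:
        free.append((cursor, window_end))
    return free


def at(hour):
    """Shorthand for a time on one hypothetical day."""
    return datetime(2025, 1, 15, hour)


# Assumption: busy intervals pooled from two calendars; the first two overlap.
busy = [(at(10), at(12)), (at(11), at(13)), (at(15), at(16))]
slots = free_slots(at(9), at(17), busy)
print([(s.hour, e.hour) for s, e in slots])
# [(9, 10), (13, 15), (16, 17)]
```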

### settings

| Method | Endpoint | Summary | Operation ID |
|--------|----------|---------|-------------|
| GET | `/calendars/users/{userIdentifier}/settings` | List all user calendar settings of the authenticated user | `Listsettings` |
| GET | `/calendars/users/{userIdentifier}/settings/{settingId}` | Get the specified user calendar settings of the authenticated user | `Getsetting` |
| PATCH | `/calendars/users/{userIdentifier}/settings/{settingId}` | Patch the specified user calendar settings of the authenticated user | `Patchsetting` |
