# Zoom Chatbot API

Authoritative endpoint inventory for the Zoom Chatbot API. This file mirrors the official Zoom API Hub OpenAPI document for this product area.

## Canonical Source

- OpenAPI JSON: https://developers.zoom.us/api-hub/chatbot/methods/endpoints.json
- Base URL: `https://api.zoom.us/v2`
- Authentication details: [authentication.md](authentication.md)

## Notes

- Endpoint methods and paths below are generated from the official Zoom API Hub `paths` object.
- Scopes are defined per operation and frequently use granular names. Check the API Hub operation page for the exact scopes before implementing a call.
- Use this file for endpoint discovery and inventory. Use `../examples/` for orchestration patterns, not as the canonical source of path names.
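
One way to cross-check scopes is to read them from the OpenAPI document itself. This is a minimal sketch, assuming the document lists scopes in the standard OpenAPI `security` field, which this file does not confirm. The helper `scopes_by_operation`, the scheme name `oauth_placeholder`, and the scope `placeholder:scope` are hypothetical, not Zoom identifiers.

```python
# Keys of an OpenAPI path item that describe operations.
HTTP_METHODS = {"get", "put", "post", "delete", "options", "head", "patch", "trace"}


def scopes_by_operation(spec):
    """Hypothetical helper: map each operationId to the scopes it mentions."""
    default_security = spec.get("security", [])
    result = {}
    for path_item in spec.get("paths", {}).values():
        for method, operation in path_item.items():
            if method not in HTTP_METHODS:
                continue  # skip non-operation keys such as "parameters"
            # Operation-level security overrides the document-level default.
            requirements = operation.get("security", default_security)
            scopes = {
                scope
                for requirement in requirements
                for names in requirement.values()
                for scope in names
            }
            result[operation["operationId"]] = sorted(scopes)
    return result


# Assumption: scopes live under "security". The scheme and scope names
# here are placeholders, not real Zoom values.
sample_spec = {
    "paths": {
        "/im/chat/messages": {
            "post": {
                "operationId": "sendChatbot",
                "security": [{"oauth_placeholder": ["placeholder:scope"]}],
            }
        }
    }
}

print(scopes_by_operation(sample_spec))  # {'sendChatbot': ['placeholder:scope']}
```

OpenAPI treats entries in a `security` list as alternatives, and this sketch flattens them into one set. Treat the result as a list of candidates to confirm on the operation page.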

## Coverage

| Metric | Value |
|--------|-------|
| Endpoint operations | 4 |
| Path templates | 3 |
| Tags | 1 |

## Tag Index

| Tag | Operations |
|-----|------------|
| Chatbot Messages | 4 |
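
The Coverage and Tag Index counts can be recomputed from an OpenAPI `paths` object, which helps detect drift from the canonical source. This is a minimal sketch, assuming standard OpenAPI structure. The `coverage` helper is hypothetical, and the sample spec is a hand-written stand-in built from the endpoints in this file, not the generator that produced it.

```python
from collections import Counter

# Keys of an OpenAPI path item that describe operations.
HTTP_METHODS = {"get", "put", "post", "delete", "options", "head", "patch", "trace"}


def coverage(spec):
    """Hypothetical helper: count operations, path templates, and tags."""
    operations = [
        operation
        for path_item in spec["paths"].values()
        for method, operation in path_item.items()
        if method in HTTP_METHODS
    ]
    per_tag = Counter(tag for op in operations for tag in op.get("tags", []))
    return {
        "operations": len(operations),
        "path_templates": len(spec["paths"]),
        "tags": len(per_tag),
        "operations_per_tag": dict(per_tag),
    }


# Assumption: hand-written stand-in for the downloaded endpoints.json.
tagged = {"tags": ["Chatbot Messages"]}
sample_spec = {
    "paths": {
        "/im/chat/messages": {"post": tagged},
        "/im/chat/messages/{message_id}": {"delete": tagged, "put": tagged},
        "/im/chat/users/{userId}/unfurls/{triggerId}": {"post": tagged},
    }
}

print(coverage(sample_spec))
```

There are more operations (4) than path templates (3) because DELETE and PUT share `/im/chat/messages/{message_id}`.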

## Endpoints by Tag

### Chatbot Messages

| Method | Endpoint | Summary | Operation ID |
|--------|----------|---------|-------------|
| POST | `/im/chat/messages` | Send Chatbot messages | `sendChatbot` |
| DELETE | `/im/chat/messages/{message_id}` | Delete a Chatbot message | `deleteAChatbotMessage` |
| PUT | `/im/chat/messages/{message_id}` | Edit a Chatbot message | `editChatbotMessage` |
| POST | `/im/chat/users/{userId}/unfurls/{triggerId}` | Link Unfurls | `unfurlingLink` |
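
The table can be turned into concrete requests by joining the base URL with a filled-in path template. This is a minimal sketch that builds requests without sending them, assuming bearer-token authentication and JSON request bodies (confirm both in [authentication.md](authentication.md) and the API Hub operation page). The `build_request` helper, the token, and the message ID are hypothetical, and body fields are left to the caller because this file does not list them.

```python
import json
from urllib.parse import quote
from urllib.request import Request

BASE_URL = "https://api.zoom.us/v2"

# Operation ID -> (method, path template), copied from the endpoint table.
OPERATIONS = {
    "sendChatbot": ("POST", "/im/chat/messages"),
    "deleteAChatbotMessage": ("DELETE", "/im/chat/messages/{message_id}"),
    "editChatbotMessage": ("PUT", "/im/chat/messages/{message_id}"),
    "unfurlingLink": ("POST", "/im/chat/users/{userId}/unfurls/{triggerId}"),
}


def build_request(operation_id, token, body=None, **path_params):
    """Hypothetical helper: build (but do not send) a request for an operation."""
    method, template = OPERATIONS[operation_id]
    # Percent-encode each value so reserved characters stay inside one segment.
    encoded = {name: quote(value, safe="") for name, value in path_params.items()}
    url = BASE_URL + template.format(**encoded)  # KeyError if a parameter is missing
    headers = {"Authorization": f"Bearer {token}"}  # assumption: bearer token
    data = None
    if body is not None:
        data = json.dumps(body).encode("utf-8")  # assumption: JSON body
        headers["Content-Type"] = "application/json"
    return Request(url, data=data, headers=headers, method=method)


# Placeholder token and message ID; the empty body stands in for real fields.
request = build_request("editChatbotMessage", "TOKEN", body={}, message_id="abc/123")
print(request.get_method(), request.full_url)
# PUT https://api.zoom.us/v2/im/chat/messages/abc%2F123
```

Path parameter names must match the templates exactly: `message_id` is snake case, while `userId` and `triggerId` are camel case. Passing the result to `urllib.request.urlopen` would send it.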
