# Zoom Clips API

Authoritative endpoint inventory for Clips. This file mirrors the official Zoom API Hub OpenAPI document for this product area.

## Canonical Source

- OpenAPI JSON: https://developers.zoom.us/api-hub/clips/methods/endpoints.json
- Base URL: `https://api.zoom.us/`
- Authentication details: [authentication.md](authentication.md)

## Notes

- Endpoint methods and paths below are generated from the official Zoom API Hub `paths` object.
- Scopes are defined per operation and are often granular. Check the API Hub operation page for the exact scopes before implementing a call.
- Use this file for endpoint discovery and inventory. Use `../examples/` for orchestration patterns, not as the canonical source of path names.

## Coverage

| Metric | Value |
|--------|-------|
| Endpoint operations | 13 |
| Path templates | 11 |
| Tags | 7 |

## Tag Index

| Tag | Operations |
|-----|------------|
| Clips | 3 |
| Collaborator | 1 |
| Comment | 2 |
| Download | 1 |
| Single | 1 |
| Transfer | 2 |
| Upload | 3 |
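
The Coverage and Tag Index counts can be re-derived from the OpenAPI JSON to check whether this file has drifted. The following is a minimal sketch, assuming the document uses the standard OpenAPI layout (`paths`, then HTTP method, then an operation with a `tags` list); `summarize` and `fetch_spec` are hypothetical helper names.

```python
import json
from collections import Counter
from urllib.request import urlopen

SPEC_URL = "https://developers.zoom.us/api-hub/clips/methods/endpoints.json"

# Path items can also hold non-operation keys such as "parameters" or "summary".
HTTP_METHODS = {"get", "put", "post", "delete", "options", "head", "patch", "trace"}


def fetch_spec(url: str = SPEC_URL) -> dict:
    """Hypothetical helper: download and parse the OpenAPI document."""
    with urlopen(url, timeout=30) as response:
        return json.load(response)


def summarize(spec: dict) -> dict:
    """Hypothetical helper: count operations, path templates, and operations per tag."""
    # Assumption: standard OpenAPI layout of paths -> method -> operation.
    paths = spec.get("paths", {})
    operations = 0
    tags = Counter()
    for path_item in paths.values():
        for method, operation in path_item.items():
            if method not in HTTP_METHODS:
                continue
            operations += 1
            tags.update(operation.get("tags", []))
    return {"operations": operations, "paths": len(paths), "tags": dict(tags)}
```

Calling `summarize(fetch_spec())` yields numbers to compare with the two tables. Operations outnumber path templates because one path, such as `/clips/{clipId}`, can carry several methods.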

## Endpoints by Tag

### Clips

| Method | Endpoint | Summary | Operation ID |
|--------|----------|---------|-------------|
| GET | `/clips` | List all clips | `GetUserClips` |
| GET | `/clips/{clipId}` | Get a clip | `GetClipById` |
| GET | `/clips/{clipId}/collaborators` | Get collaborators of a clip | `GetClipCollaborators` |
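
The three read operations share one request shape. This is a minimal sketch, assuming an OAuth bearer token and JSON responses; the function names are hypothetical and query parameters are omitted.

```python
import json
from urllib.parse import quote
from urllib.request import Request, urlopen

BASE_URL = "https://api.zoom.us"


def get_json(path: str, token: str, opener=urlopen) -> dict:
    """Hypothetical helper: send an authenticated GET and parse the JSON body."""
    request = Request(
        BASE_URL + path,
        headers={"Authorization": f"Bearer {token}"},  # Assumption: bearer auth.
        method="GET",
    )
    with opener(request, timeout=30) as response:
        return json.load(response)


def list_clips(token: str, opener=urlopen) -> dict:
    return get_json("/clips", token, opener)


def get_clip(clip_id: str, token: str, opener=urlopen) -> dict:
    # safe="" percent-encodes "/" so the ID stays a single path segment.
    return get_json(f"/clips/{quote(clip_id, safe='')}", token, opener)


def get_collaborators(clip_id: str, token: str, opener=urlopen) -> dict:
    return get_json(f"/clips/{quote(clip_id, safe='')}/collaborators", token, opener)
```

The `opener` argument defaults to `urlopen` and exists so the calls can be exercised with a stub instead of the network.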

### Collaborator

| Method | Endpoint | Summary | Operation ID |
|--------|----------|---------|-------------|
| DELETE | `/clips/{clipId}/collaborators` | Remove the collaborator from a clip | `DeleteCollaborator` |

### Comment

| Method | Endpoint | Summary | Operation ID |
|--------|----------|---------|-------------|
| GET | `/clips/{clipId}/comments` | List clip comments | `Listclipcomments` |
| DELETE | `/clips/{clipId}/comments/{commentId}` | Delete a comment | `Deleteacomment` |
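
Comments are nested under a clip, so deleting one needs both `clipId` and `commentId`. A minimal sketch of the two requests, assuming bearer auth; the function names are hypothetical.

```python
from urllib.parse import quote
from urllib.request import Request

BASE_URL = "https://api.zoom.us"


def _comments_url(clip_id: str) -> str:
    # Encode the ID so it stays a single path segment.
    return f"{BASE_URL}/clips/{quote(clip_id, safe='')}/comments"


def build_list_comments(clip_id: str, token: str) -> Request:
    """Hypothetical helper for GET /clips/{clipId}/comments."""
    headers = {"Authorization": f"Bearer {token}"}  # Assumption: bearer auth.
    return Request(_comments_url(clip_id), headers=headers, method="GET")


def build_delete_comment(clip_id: str, comment_id: str, token: str) -> Request:
    """Hypothetical helper for DELETE /clips/{clipId}/comments/{commentId}."""
    url = f"{_comments_url(clip_id)}/{quote(comment_id, safe='')}"
    headers = {"Authorization": f"Bearer {token}"}
    return Request(url, headers=headers, method="DELETE")
```

A typical flow would list the comments first and take `commentId` from that response.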

### Download

| Method | Endpoint | Summary | Operation ID |
|--------|----------|---------|-------------|
| GET | `/clips/{clipId}/download` | Download a clip | `downloadClip` |
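
Video files can be large, so streaming to disk is safer than reading the whole body into memory. This sketch assumes the endpoint returns the media bytes (directly or after a redirect) rather than a JSON document, along with bearer auth; `download_clip` is a hypothetical name.

```python
import shutil
from urllib.parse import quote
from urllib.request import Request, urlopen

BASE_URL = "https://api.zoom.us"


def download_clip(clip_id: str, token: str, dest: str, opener=urlopen) -> str:
    """Hypothetical helper: stream the response body into the file at dest."""
    request = Request(
        f"{BASE_URL}/clips/{quote(clip_id, safe='')}/download",
        headers={"Authorization": f"Bearer {token}"},  # Assumption: bearer auth.
        method="GET",
    )
    # Assumption: the body is the media file itself.
    with opener(request, timeout=60) as response, open(dest, "wb") as out:
        shutil.copyfileobj(response, out, 1024 * 1024)  # Copy in 1 MiB chunks.
    return dest
```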

### Single

| Method | Endpoint | Summary | Operation ID |
|--------|----------|---------|-------------|
| DELETE | `/clips/{clipId}` | Delete a clip (soft delete) | `DeleteClip` |
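
A retry-friendly delete can treat a missing clip as a non-fatal outcome. This is a sketch, assuming the API answers `404` for a clip it cannot find, plus bearer auth; `delete_clip` is a hypothetical name.

```python
from urllib.error import HTTPError
from urllib.parse import quote
from urllib.request import Request, urlopen

BASE_URL = "https://api.zoom.us"


def delete_clip(clip_id: str, token: str, opener=urlopen) -> bool:
    """Hypothetical helper: True if the delete succeeded, False if not found."""
    request = Request(
        f"{BASE_URL}/clips/{quote(clip_id, safe='')}",
        headers={"Authorization": f"Bearer {token}"},  # Assumption: bearer auth.
        method="DELETE",
    )
    try:
        with opener(request, timeout=30):
            return True
    except HTTPError as error:
        if error.code == 404:  # Assumption: 404 means the clip was not found.
            return False
        raise  # Auth, scope, and rate-limit errors still reach the caller.
```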

### Transfer

| Method | Endpoint | Summary | Operation ID |
|--------|----------|---------|-------------|
| POST | `/clips/transfers` | Transfer clips owner | `Transferclipsowner` |
| GET | `/clips/transfers/{taskId}` | Transfer task status check | `Transfertaskstatuscheck` |
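
The `taskId` path suggests an asynchronous pattern: start the transfer, then poll its status. A minimal sketch, assuming JSON bodies and bearer auth; the payload and response field names are not listed here, so the caller supplies them through the hypothetical `get_task_id` and `is_done` callbacks.

```python
import json
import time
from urllib.parse import quote
from urllib.request import Request, urlopen

BASE_URL = "https://api.zoom.us"


def call(method, path, token, payload=None, opener=urlopen):
    """Hypothetical helper: send a request and parse the JSON response."""
    headers = {"Authorization": f"Bearer {token}"}  # Assumption: bearer auth.
    data = None
    if payload is not None:
        data = json.dumps(payload).encode("utf-8")
        headers["Content-Type"] = "application/json"
    request = Request(BASE_URL + path, data=data, headers=headers, method=method)
    with opener(request, timeout=30) as response:
        return json.load(response)


def transfer_and_wait(token, payload, get_task_id, is_done,
                      interval=5.0, max_polls=60,
                      opener=urlopen, sleep=time.sleep):
    """Hypothetical helper: start a transfer and poll until is_done(status)."""
    started = call("POST", "/clips/transfers", token, payload, opener)
    # Assumption: the POST response contains the taskId in some field.
    task_id = quote(str(get_task_id(started)), safe="")
    for _ in range(max_polls):
        status = call("GET", f"/clips/transfers/{task_id}", token, opener=opener)
        if is_done(status):
            return status
        sleep(interval)
    raise TimeoutError(f"transfer task {task_id} still pending after {max_polls} polls")
```

`is_done` should return true for failed tasks as well as successful ones, so a failure ends the loop instead of running into the timeout.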

### Upload

| Method | Endpoint | Summary | Operation ID |
|--------|----------|---------|-------------|
| POST | `/clips/files` | Upload clip file | `UploadClipFile` |
| POST | `/clips/files/multipart` | Upload clip multipart files | `UploadIqMultipartClipFile` |
| POST | `/clips/files/multipart/upload_events` | Initiate and complete the multipart file upload for a clip | `InitiateAndCompleteAClipMultipartUpload.` |
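
The summaries suggest a three-step multipart flow: initiate through `upload_events`, send each part to `/clips/files/multipart`, then complete through `upload_events` again. The sketch below shows only that ordering. The `initiate`, `upload_part`, and `complete` callbacks are hypothetical wrappers for the HTTP calls; request bodies, part-size limits, and the upload host should come from the API Hub operation pages.

```python
from typing import Any, Callable, Iterator, List


def iter_parts(path: str, part_size: int) -> Iterator[bytes]:
    """Yield chunks of bytes without loading the whole file into memory."""
    if part_size <= 0:
        raise ValueError("part_size must be positive")
    with open(path, "rb") as source:
        while True:
            chunk = source.read(part_size)
            if not chunk:
                return
            yield chunk


def multipart_upload(
    path: str,
    part_size: int,
    initiate: Callable[[], Any],
    upload_part: Callable[[Any, bytes], Any],
    complete: Callable[[Any, List[Any]], Any],
) -> Any:
    """Hypothetical orchestration; each callback wraps one HTTP call."""
    # Step 1: POST /clips/files/multipart/upload_events (initiate).
    context = initiate()
    # Step 2: POST /clips/files/multipart once per part, keeping each result.
    receipts = [
        upload_part(context, chunk)
        for chunk in iter_parts(path, part_size)
    ]
    # Step 3: POST /clips/files/multipart/upload_events (complete).
    return complete(context, receipts)
```

For a file that fits in one request, `POST /clips/files` avoids this sequence.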
