# Zoom Cobrowse SDK API

Authoritative endpoint inventory for Cobrowse SDK. This file mirrors the official Zoom API Hub OpenAPI document for this product area.

## Canonical Source

- OpenAPI JSON: https://developers.zoom.us/api-hub/cobrowse-sdk/methods/endpoints.json
- Base URL: `https://api.zoom.us/v2`
- Authentication details: [authentication.md](authentication.md)

## Notes

- Endpoint methods and paths below are generated from the `paths` object of the official Zoom API Hub OpenAPI document.
- Scopes are defined per operation and often use granular names. Check the operation's API Hub page for the exact scopes before implementing a call.
- Use this file for endpoint discovery and inventory. Use `../examples/` for orchestration patterns, not as the canonical source of path names.
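
To check this inventory against the OpenAPI JSON, flatten the `paths` object into one row per operation. This is a minimal sketch, assuming the document follows the standard OpenAPI layout (`paths`, then a lowercase HTTP method, then `summary` and `operationId`). It is not the generator used for this file. `list_operations`, `fetch_spec`, and `sample_spec` are hypothetical names.

```python
import json
from urllib.request import urlopen

SPEC_URL = "https://developers.zoom.us/api-hub/cobrowse-sdk/methods/endpoints.json"

# A path item can also hold non-operation keys (such as "parameters"),
# so only these HTTP method keys are treated as operations.
HTTP_METHODS = ("get", "put", "post", "delete", "options", "head", "patch", "trace")


def list_operations(spec):
    """Hypothetical helper: return (method, path, summary, operationId) rows."""
    rows = []
    for path, item in spec.get("paths", {}).items():
        for method in HTTP_METHODS:
            operation = item.get(method)
            if operation is None:
                continue
            rows.append((
                method.upper(),
                path,
                operation.get("summary", ""),
                operation.get("operationId", ""),
            ))
    return rows


def fetch_spec(url=SPEC_URL):
    """Hypothetical helper: download and parse the OpenAPI JSON (needs network access)."""
    with urlopen(url, timeout=30) as response:
        return json.load(response)


# Assumption: a trimmed, hand-written stand-in for the real document.
sample_spec = {
    "paths": {
        "/cobrowsesdk/live_sessions": {
            "parameters": [],
            "get": {"summary": "List live sessions", "operationId": "Listlivesessions"},
        }
    }
}

for row in list_operations(sample_spec):
    print(" | ".join(row))
# GET | /cobrowsesdk/live_sessions | List live sessions | Listlivesessions
```

To run the check against the live document, pass `fetch_spec()` in place of `sample_spec` and compare the rows with the endpoint tables in this file.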

## Coverage

| Metric | Value |
|--------|-------|
| Endpoint operations | 4 |
| Path templates | 4 |
| Tags | 1 |

## Tag Index

| Tag | Operations |
|-----|------------|
| Sessions | 4 |
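
The Coverage and Tag Index counts can be reproduced from the endpoint list. This is a minimal sketch, assuming an operation is one method and path pair, a path template is one distinct path, and each operation carries a single tag. The variable names are hypothetical.

```python
from collections import Counter

# (method, path template, tag) for each operation in this inventory.
# Assumption: each operation has exactly one tag.
operations = [
    ("GET", "/cobrowsesdk/live_sessions", "Sessions"),
    ("GET", "/cobrowsesdk/past_sessions", "Sessions"),
    ("GET", "/cobrowsesdk/sessions/{sessionId}", "Sessions"),
    ("GET", "/cobrowsesdk/sessions/{sessionId}/users", "Sessions"),
]

# Operations per tag, as in the Tag Index table.
tag_index = Counter(tag for _method, _path, tag in operations)

coverage = {
    "Endpoint operations": len(operations),
    # A set removes duplicates when several methods share one path.
    "Path templates": len({path for _method, path, _tag in operations}),
    "Tags": len(tag_index),
}

print(coverage)         # {'Endpoint operations': 4, 'Path templates': 4, 'Tags': 1}
print(dict(tag_index))  # {'Sessions': 4}
```

The operation and path template counts match here because every path exposes only `GET`.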

## Endpoints by Tag

### Sessions

| Method | Endpoint | Summary | Operation ID |
|--------|----------|---------|-------------|
| GET | `/cobrowsesdk/live_sessions` | List live sessions | `Listlivesessions` |
| GET | `/cobrowsesdk/past_sessions` | List past sessions | `Listpastsession` |
| GET | `/cobrowsesdk/sessions/{sessionId}` | Get session details | `Getasession` |
| GET | `/cobrowsesdk/sessions/{sessionId}/users` | List session users | `Listsessionusers` |
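
Each request URL is the base URL plus one of these path templates. This is a minimal sketch, assuming the token is sent as an `Authorization: Bearer` header (confirm in [authentication.md](authentication.md)), `sessionId` is percent-encoded once, and responses are JSON. `build_request`, `send`, and the placeholder values are hypothetical, not part of a Zoom SDK.

```python
import json
from urllib.parse import quote, urlencode
from urllib.request import Request, urlopen

BASE_URL = "https://api.zoom.us/v2"

# Operation ID to path template, copied from the Sessions table.
ENDPOINTS = {
    "Listlivesessions": "/cobrowsesdk/live_sessions",
    "Listpastsession": "/cobrowsesdk/past_sessions",
    "Getasession": "/cobrowsesdk/sessions/{sessionId}",
    "Listsessionusers": "/cobrowsesdk/sessions/{sessionId}/users",
}


def build_request(operation_id, token, session_id=None, params=None):
    """Hypothetical helper: build (but do not send) a GET request."""
    path = ENDPOINTS[operation_id]
    if "{sessionId}" in path:
        if not session_id:
            raise ValueError(f"{operation_id} requires a sessionId")
        # Assumption: single percent-encoding; safe="" also escapes "/".
        path = path.replace("{sessionId}", quote(session_id, safe=""))
    url = BASE_URL + path
    if params:
        url += "?" + urlencode(params)
    # Assumption: bearer token authentication.
    headers = {"Authorization": f"Bearer {token}", "Accept": "application/json"}
    return Request(url, headers=headers, method="GET")


def send(request):
    """Hypothetical helper: send the request and parse the body, assumed to be JSON."""
    with urlopen(request, timeout=30) as response:
        return json.load(response)


# Placeholder token and session ID, for illustration only.
request = build_request("Listsessionusers", "YOUR_TOKEN", session_id="demo/session")
print(request.full_url)
# https://api.zoom.us/v2/cobrowsesdk/sessions/demo%2Fsession/users
```

Keeping request construction separate from `send` lets you inspect URLs without network access. This inventory does not list query parameters, so take any `params` keys from the operation's API Hub page.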
