# Zoom Commerce API

Authoritative endpoint inventory for Commerce. This file mirrors the official Zoom API Hub OpenAPI document for this product area.

## Canonical Source

- OpenAPI JSON: https://developers.zoom.us/api-hub/commerce/methods/endpoints.json
- Base URL: `https://api.zoom.us/v2`
- Authentication details: [authentication.md](authentication.md)
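
Every path template in this file is relative to the base URL. A minimal sketch of turning a template into a request, assuming an OAuth access token sent as a `Bearer` header (confirm in [authentication.md](authentication.md)). The helper `build_request`, the token, and the account key are hypothetical.

```python
from urllib.parse import quote
from urllib.request import Request

BASE_URL = "https://api.zoom.us/v2"


def build_request(method, template, token, **params):
    """Hypothetical helper: fill a path template and attach the token (nothing is sent)."""
    # Percent-encode each value so characters such as "/" cannot alter the path.
    encoded = {name: quote(value, safe="") for name, value in params.items()}
    return Request(
        BASE_URL + template.format(**encoded),
        method=method,
        headers={"Authorization": f"Bearer {token}"},  # assumed auth scheme
    )


# Placeholder token and account key.
req = build_request("GET", "/commerce/accounts/{accountKey}", "ACCESS_TOKEN", accountKey="acct-123")
print(req.get_method(), req.full_url)  # GET https://api.zoom.us/v2/commerce/accounts/acct-123
```

Pass the result to `urllib.request.urlopen` to send it.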

## Notes

- Endpoint methods and paths below are generated from the official Zoom API Hub `paths` object.
- Scopes are defined per operation and are often granular. Check the API Hub operation page for the exact scopes before implementing a call.
- Use this file for endpoint discovery and inventory. Use `../examples/` for orchestration patterns, not as the canonical source of path names.
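
One way to derive inventory rows from a `paths` object is sketched here, assuming the standard OpenAPI layout (path, then HTTP method, then an operation with `summary` and `operationId`). This is not the generator used for this file; `inventory_rows` and the trimmed `sample` spec are hypothetical.

```python
# Path items can also hold non-operation keys such as "parameters", so filter on HTTP verbs.
HTTP_METHODS = {"get", "put", "post", "delete", "options", "head", "patch", "trace"}


def inventory_rows(spec):
    """Hypothetical helper: yield one Markdown table row per operation."""
    for path, item in spec["paths"].items():
        for method, op in item.items():
            if method in HTTP_METHODS:
                summary = op.get("summary", "")
                op_id = op.get("operationId", "")
                yield f"| {method.upper()} | `{path}` | {summary} | `{op_id}` |"


# Trimmed stand-in for the real OpenAPI document.
sample = {
    "paths": {
        "/commerce/account": {
            "parameters": [],
            "post": {"summary": "Create an end customer account", "operationId": "createAccount"},
        }
    }
}

rows = list(inventory_rows(sample))
print(rows[0])
```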

## Coverage

| Metric | Value |
|--------|-------|
| Endpoint operations | 33 |
| Path templates | 31 |
| Tags | 8 |
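
As a quick consistency check against the endpoint tables, the two counts differ because `/commerce/deal_registrations/{dealRegKey}` and `/commerce/quotes/{quoteReferenceId}` each carry both a GET and a PATCH operation. The symbols here are introduced only for this check.

$$
N_{\text{templates}} = N_{\text{operations}} - N_{\text{extra methods}} = 33 - 2 = 31
$$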

## Tag Index

| Tag | Operations |
|-----|------------|
| Account Management | 4 |
| Billing | 3 |
| Deal Registration | 5 |
| Order | 4 |
| Platform | 3 |
| Product Catalog | 3 |
| Quote | 6 |
| Subscription | 5 |
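
These per-tag counts can serve as a drift check against the upstream document. A small sketch, assuming each operation lists its tag in the standard OpenAPI `tags` array under the names above; `tag_drift` and the one-operation `stub` spec are hypothetical.

```python
from collections import Counter

HTTP_METHODS = {"get", "put", "post", "delete", "options", "head", "patch", "trace"}

# Counts copied from the tag index.
EXPECTED = {
    "Account Management": 4, "Billing": 3, "Deal Registration": 5, "Order": 4,
    "Platform": 3, "Product Catalog": 3, "Quote": 6, "Subscription": 5,
}


def tag_drift(spec):
    """Hypothetical helper: map each mismatched tag to (expected, actual)."""
    actual = Counter(
        tag
        for item in spec["paths"].values()
        for method, op in item.items()
        if method in HTTP_METHODS
        for tag in op.get("tags", [])  # assumed location of the tag name
    )
    return {
        tag: (EXPECTED.get(tag, 0), actual[tag])
        for tag in EXPECTED.keys() | actual.keys()
        if EXPECTED.get(tag, 0) != actual[tag]
    }


stub = {"paths": {"/commerce/billing_documents": {"get": {"tags": ["Billing"]}}}}
drift = tag_drift(stub)
print(sum(EXPECTED.values()), drift["Billing"])  # 33 (3, 1)
```

An empty result against the real OpenAPI JSON means the per-tag counts still match.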

## Endpoints by Tag

### Account Management

| Method | Endpoint | Summary | Operation ID |
|--------|----------|---------|-------------|
| POST | `/commerce/account` | Create an end customer account | `createAccount` |
| POST | `/commerce/account/{accountKey}/contacts` | Add contacts to an existing end customer or your own account. | `addAccountContact` |
| GET | `/commerce/accounts` | Get the list of all accounts associated with a Zoom Partner/Sub-Reseller, by the account type | `getAllAccounts` |
| GET | `/commerce/accounts/{accountKey}` | Get the account details for a Zoom Partner/Subreseller/End Customer | `getAccountDetails` |
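
The write operations use the singular `/commerce/account` prefix, while the reads use the plural `/commerce/accounts`. A minimal sketch of both, assuming JSON request bodies and `Bearer` authentication. The helper `post_json`, the token, and the account key are hypothetical, and the payloads are left empty because their schemas live on the API Hub operation pages.

```python
import json
from urllib.parse import quote
from urllib.request import Request

BASE_URL = "https://api.zoom.us/v2"
AUTH = {"Authorization": "Bearer ACCESS_TOKEN"}  # placeholder token, assumed scheme


def post_json(path, payload):
    """Hypothetical helper: build (but do not send) a JSON POST request."""
    return Request(
        BASE_URL + path,
        data=json.dumps(payload).encode("utf-8"),
        method="POST",
        headers={**AUTH, "Content-Type": "application/json"},  # assumed body format
    )


account_key = quote("acct-123", safe="")  # hypothetical account key

create = post_json("/commerce/account", {})  # createAccount: singular prefix
add_contacts = post_json(f"/commerce/account/{account_key}/contacts", {})  # addAccountContact
lookup = Request(f"{BASE_URL}/commerce/accounts/{account_key}", headers=AUTH)  # getAccountDetails: plural prefix
```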

### Billing

| Method | Endpoint | Summary | Operation ID |
|--------|----------|---------|-------------|
| GET | `/commerce/billing_documents` | Gets all billing documents for a distributor or a reseller | `getAllBillingDocs` |
| GET | `/commerce/billing_documents/{documentNumber}/document` | Gets the PDF document for the billing document ID | `downloadBillingDoc` |
| GET | `/commerce/invoices/{invoiceNumber}` | Get detailed information about a specific invoice for a distributor or a reseller | `getInvoiceDetail` |

### Deal Registration

| Method | Endpoint | Summary | Operation ID |
|--------|----------|---------|-------------|
| GET | `/commerce/campaigns` | Retrieves all valid Zoom Campaigns which a deal registration can be associated with. | `getCampaigns` |
| POST | `/commerce/deal_registration` | Creates a new deal registration for a partner | `createDealReg` |
| GET | `/commerce/deal_registrations` | Gets all valid Deal Registrations for a partner | `getAllDealRegs` |
| GET | `/commerce/deal_registrations/{dealRegKey}` | Get details of a deal registration by registration number | `getDealRegDetails` |
| PATCH | `/commerce/deal_registrations/{dealRegKey}` | Updates an existing deal registration | `Updatesanexistingdealregistration` |
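
Reading and updating a registration share one path and differ only by method. A minimal sketch, assuming the PATCH body is JSON containing only the fields to change; `deal_reg_request`, the registration key, and the `exampleField` name are hypothetical.

```python
import json
from urllib.parse import quote
from urllib.request import Request

BASE_URL = "https://api.zoom.us/v2"


def deal_reg_request(deal_reg_key, token, changes=None):
    """Hypothetical helper: GET when no changes are given, PATCH otherwise."""
    url = f"{BASE_URL}/commerce/deal_registrations/{quote(deal_reg_key, safe='')}"
    headers = {"Authorization": f"Bearer {token}"}  # assumed auth scheme
    if changes is None:
        return Request(url, method="GET", headers=headers)
    headers["Content-Type"] = "application/json"  # assumed body format
    return Request(url, data=json.dumps(changes).encode("utf-8"), method="PATCH", headers=headers)


read = deal_reg_request("DR-001", "ACCESS_TOKEN")
update = deal_reg_request("DR-001", "ACCESS_TOKEN", {"exampleField": "value"})  # hypothetical field
```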

### Order

| Method | Endpoint | Summary | Operation ID |
|--------|----------|---------|-------------|
| POST | `/commerce/order` | Create a subscription order for a Zoom partner | `createOrder` |
| POST | `/commerce/order/preview` | Preview delta order metrics and subscriptions in an order | `createOrderPreview` |
| GET | `/commerce/orders` | Gets all orders for a Zoom partner. | `getAllOrders` |
| GET | `/commerce/orders/{orderReferenceId}` | Get order details by order reference ID | `getOrderDetails` |
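
One plausible use of the preview endpoint is to gate order creation on a review of its result. `place_order`, the `send` and `approve` callables, and the stub are hypothetical.

```python
def place_order(send, preview_payload, order_payload, approve):
    """Hypothetical flow: preview the order, then create it only if approved.

    send(method, path, body) performs the HTTP call and returns the parsed response.
    """
    preview = send("POST", "/commerce/order/preview", preview_payload)
    if not approve(preview):
        return None
    return send("POST", "/commerce/order", order_payload)


calls = []


def stub_send(method, path, body):
    """Offline stand-in that records each call."""
    calls.append((method, path))
    return {"path": path}


order = place_order(stub_send, {}, {}, approve=lambda preview: True)
```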

### Platform

| Method | Endpoint | Summary | Operation ID |
|--------|----------|---------|-------------|
| POST | `/commerce/file` | Upload a PDF attachment for a deal registration or quote | `uploadFile` |
| GET | `/commerce/files/{associatedReferenceId}/details` | Get details of all files associated with a quote or deal registration | `allFileDetails` |
| GET | `/commerce/files/{documentReferenceId}` | Download a file associated with a quote or deal registration | `downloadFile.` |

### Product Catalog

| Method | Endpoint | Summary | Operation ID |
|--------|----------|---------|-------------|
| POST | `/commerce/catalog` | Get the Zoom product catalog for a Zoom partner | `getOffers` |
| GET | `/commerce/catalog/{offerId}` | Get the details of a Zoom product or offer | `getOfferDetail` |
| GET | `/commerce/pricebooks` | Get the pricebook as a downloadable file | `downloadPricebook` |
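
`getOffers` retrieves data but uses POST, so client logic keyed only on the HTTP method (a retry policy, for example) would treat it as a write. A small sketch of handling that exception, assuming the catalog call has no side effects; `is_read_only` is a hypothetical helper.

```python
# Assumption: this POST only retrieves data, based on its summary.
READ_STYLE_POSTS = {"/commerce/catalog"}


def is_read_only(method, template):
    """Hypothetical helper: True for GETs and for POSTs listed as reads."""
    method = method.upper()
    return method == "GET" or (method == "POST" and template in READ_STYLE_POSTS)


print(is_read_only("POST", "/commerce/catalog"))  # True
print(is_read_only("POST", "/commerce/order"))  # False
```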

### Quote

| Method | Endpoint | Summary | Operation ID |
|--------|----------|---------|-------------|
| POST | `/commerce/quote` | Create a subscription quote for a Zoom partner | `createQuote` |
| POST | `/commerce/quote/preview` | Preview delta quote metrics and subscriptions in a quote | `createQuotePreview` |
| GET | `/commerce/quotes` | Get all quotes for a Zoom partner | `getAllQuotes` |
| GET | `/commerce/quotes/{quoteReferenceId}` | Get quote details by quote reference ID | `getQuoteDetails` |
| PATCH | `/commerce/quotes/{quoteReferenceId}` | Update a subscription quote for a Zoom partner | `updateQuote` |
| PATCH | `/commerce/quotes/{quoteReferenceId}/fulfillment` | Submit a subscription quote for provisioning | `provisionQuote` |

### Subscription

| Method | Endpoint | Summary | Operation ID |
|--------|----------|---------|-------------|
| GET | `/commerce/subscriptions` | Get paid subscriptions for a Zoom partner | `getAllSubscriptions` |
| GET | `/commerce/subscriptions/{subscriptionNumber}` | Get subscription details for a given subscription number | `getSubscriptionDetails` |
| GET | `/commerce/subscriptions/{subscriptionNumber}/versions` | Get subscription changes (versions) for a given subscription number | `getSubscriptionVersions` |
| GET | `/commerce/trials` | Get trial subscriptions for a Zoom partner | `getAllTrialSubscriptions` |
| GET | `/commerce/trials/{trialReferenceId}` | Get trial details for an end customer by their Zoom account number or the trial ID | `getTrialDetails` |
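
Paid subscriptions and trials live under separate paths, and `getTrialDetails` accepts either a Zoom account number or a trial ID. A minimal sketch of both lookups; the helper names, the `get_json` callable, and the sample IDs are hypothetical.

```python
from urllib.parse import quote


def subscription_with_history(get_json, subscription_number):
    """Hypothetical helper: fetch a paid subscription and its versions."""
    base = "/commerce/subscriptions/" + quote(subscription_number, safe="")
    return {"details": get_json(base), "versions": get_json(base + "/versions")}


def trial_details(get_json, trial_reference_id):
    """Hypothetical helper: fetch trial details by `trialReferenceId`."""
    return get_json("/commerce/trials/" + quote(trial_reference_id, safe=""))


def echo(path):
    """Offline stand-in that returns the requested path."""
    return path


paid = subscription_with_history(echo, "SUB-001")
trial = trial_details(echo, "TRIAL-001")
print(paid["versions"], trial)  # /commerce/subscriptions/SUB-001/versions /commerce/trials/TRIAL-001
```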
