# Zoom Contact Center API

Authoritative endpoint inventory for Contact Center. This file mirrors the official Zoom API Hub OpenAPI document for this product area.

## Canonical Source

- OpenAPI JSON: https://developers.zoom.us/api-hub/contact-center/methods/endpoints.json
- Base URL: `https://api.zoom.us/v2`
- Authentication details: [authentication.md](authentication.md)
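
Endpoint paths in this file are templates relative to the base URL, so each `{placeholder}` must be filled in before a call. A minimal sketch, assuming the access token is sent as an `Authorization: Bearer` header (confirm in [authentication.md](authentication.md)). The helper names, the token, and the queue ID `q-123` are hypothetical.

```python
import re
from urllib.parse import quote, urlencode
from urllib.request import Request

BASE_URL = "https://api.zoom.us/v2"


def build_url(template, path_params=None, query=None):
    """Hypothetical helper: expand a path template into a full URL."""
    params = path_params or {}

    def fill(match):
        # Percent-encode the value so an ID cannot introduce extra path segments.
        # A missing parameter raises KeyError instead of producing a broken URL.
        return quote(str(params[match.group(1)]), safe="")

    url = BASE_URL + re.sub(r"\{(\w+)\}", fill, template)
    return f"{url}?{urlencode(query)}" if query else url


def build_request(method, template, token, path_params=None, query=None):
    """Hypothetical helper: prepare (but do not send) an authenticated request."""
    # Assumption: the token is passed as a bearer token.
    headers = {"Authorization": f"Bearer {token}"}
    return Request(build_url(template, path_params, query), method=method, headers=headers)


# Hypothetical token and queue ID, used with the `getQueueAgents` path.
req = build_request(
    "GET",
    "/contact_center/queues/{queueId}/agents",
    "EXAMPLE_TOKEN",
    {"queueId": "q-123"},
)
print(req.get_method(), req.full_url)
# GET https://api.zoom.us/v2/contact_center/queues/q-123/agents
```

Passing `req` to `urllib.request.urlopen` would send it; keeping construction separate makes the URL easy to check without network access.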

## Notes

- Endpoint methods and paths below are generated from the official Zoom API Hub `paths` object.
- Scopes are defined per operation and are often granular. Check the API Hub page for each operation to confirm its exact scopes before implementing it.
- Use this file for endpoint discovery and inventory. Use `../examples/` for orchestration patterns, not as the canonical source of path names.
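
Because scopes vary by operation, it can help to look them up by Operation ID. A minimal sketch, assuming the OpenAPI JSON lists scopes in the standard `security` field; the published document may record them elsewhere, so treat the API Hub operation page as the final word. The function name, the scheme name `oauth`, and the scope strings are hypothetical placeholders.

```python
HTTP_METHODS = {"get", "put", "post", "delete", "patch", "options", "head", "trace"}


def scopes_for(spec, operation_id):
    """Hypothetical helper: return one sorted scope list per security requirement."""
    for item in spec["paths"].values():
        for method, op in item.items():
            # Path items also hold non-operation keys such as "parameters".
            if method not in HTTP_METHODS or op.get("operationId") != operation_id:
                continue
            # Assumption: scopes live in the standard OpenAPI `security` field.
            # Operation-level `security` overrides the top-level default.
            requirements = op.get("security", spec.get("security", []))
            return [
                sorted(scope for scopes in req.values() for scope in scopes)
                for req in requirements
            ]
    raise KeyError(operation_id)


# Hypothetical spec fragment: the scheme and scope names are placeholders.
sample_spec = {
    "paths": {
        "/contact_center/queues": {
            "get": {
                "operationId": "listQueues",
                "security": [{"oauth": ["example:read:queues"]}],
            },
            "post": {
                "operationId": "queueCreate",
                "security": [{"oauth": ["example:write:queues"]}],
            },
        }
    }
}

print(scopes_for(sample_spec, "queueCreate"))
# [['example:write:queues']]
```

The result keeps one list per entry because OpenAPI treats separate `security` entries as alternatives.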

## Coverage

| Metric | Value |
|--------|-------|
| Endpoint operations | 278 |
| Path templates | 157 |
| Tags | 25 |

## Tag Index

| Tag | Operations |
|-----|------------|
| Address Books | 21 |
| Agent Statuses | 5 |
| Asset Library | 12 |
| Call Control | 3 |
| Campaigns | 21 |
| Dispositions | 10 |
| Engagements | 8 |
| Flows | 11 |
| Inboxes | 18 |
| Logs | 5 |
| Messaging | 1 |
| Notes | 4 |
| Operating Hours | 14 |
| Queues | 35 |
| Recordings | 4 |
| Regions | 7 |
| Reports V2(CX Analytics) | 11 |
| Reports(Legacy Reports) | 7 |
| Roles | 10 |
| Routing Profiles | 10 |
| Skills | 11 |
| SMS | 1 |
| Teams | 14 |
| Users | 22 |
| Variables | 13 |
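
The coverage and tag counts above can be recomputed from the `paths` object. An operation is one method on one path template, so a single path can contribute to more than one tag: `/contact_center/sms` is listed under Logs (`GET`) and under SMS (`POST`). A minimal sketch, assuming a standard OpenAPI layout; the function name is hypothetical and the sample is a hand-built fragment using four rows from this file.

```python
from collections import Counter

HTTP_METHODS = {"get", "put", "post", "delete", "patch", "options", "head", "trace"}


def coverage(spec):
    """Hypothetical helper: count operations, path templates, and operations per tag."""
    per_tag = Counter()
    operations = 0
    # Assumption: standard OpenAPI layout, paths -> method -> operation.
    for item in spec["paths"].values():
        for method, op in item.items():
            if method not in HTTP_METHODS:
                continue  # skip path-level keys such as "parameters"
            operations += 1
            per_tag.update(op.get("tags", []))
    metrics = {"operations": operations, "paths": len(spec["paths"]), "tags": len(per_tag)}
    return metrics, per_tag


# Hand-built fragment, not the full published document.
sample_spec = {
    "paths": {
        "/contact_center/sms": {
            "get": {"operationId": "listSMS", "tags": ["Logs"]},
            "post": {"operationId": "contactCenterSMS", "tags": ["SMS"]},
        },
        "/contact_center/voice_calls": {
            "get": {"operationId": "listVoiceCall", "tags": ["Logs"]},
        },
        "/contact_center/messages": {
            "post": {"operationId": "SendaMessage", "tags": ["Messaging"]},
        },
    }
}

metrics, per_tag = coverage(sample_spec)
print(metrics)
# {'operations': 4, 'paths': 3, 'tags': 3}
```

Running the same function on a freshly downloaded OpenAPI JSON and comparing against the tables above is one way to detect drift.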

## Endpoints by Tag

### Address Books

| Method | Endpoint | Summary | Operation ID |
|--------|----------|---------|-------------|
| GET | `/contact_center/address_books` | List address books | `listAddressBooks` |
| POST | `/contact_center/address_books` | Create an address book | `createAddressBook` |
| GET | `/contact_center/address_books/contacts/{contactId}/custom_fields` | List a contact's custom fields | `ListContactCustomFields` |
| GET | `/contact_center/address_books/custom_fields` | List an address book's custom fields | `Listaddressbookcustomfields` |
| POST | `/contact_center/address_books/custom_fields` | Create an address book custom field | `Createacustomfield` |
| DELETE | `/contact_center/address_books/custom_fields/{customFieldId}` | Delete an address book custom field | `Deleteancustomfield` |
| GET | `/contact_center/address_books/custom_fields/{customFieldId}` | Get an address book's custom field | `Getaaddressbookcustomfield` |
| PATCH | `/contact_center/address_books/custom_fields/{customFieldId}` | Update an address book custom field | `Updateacustomfield` |
| GET | `/contact_center/address_books/units` | List address book units | `listUnits` |
| POST | `/contact_center/address_books/units` | Create an address book unit | `createUnit` |
| DELETE | `/contact_center/address_books/units/{unitId}` | Delete an address book unit | `deleteUnit` |
| GET | `/contact_center/address_books/units/{unitId}` | Get an address book unit | `getUnit` |
| PATCH | `/contact_center/address_books/units/{unitId}` | Update an address book unit | `updateUnit` |
| DELETE | `/contact_center/address_books/{addressBookId}` | Delete an address book | `deleteAddressBook` |
| GET | `/contact_center/address_books/{addressBookId}` | Get an address book | `getAddressBook` |
| PATCH | `/contact_center/address_books/{addressBookId}` | Update an address book | `updateAddressBook` |
| GET | `/contact_center/address_books/{addressBookId}/contacts` | List address book contacts | `listContacts` |
| POST | `/contact_center/address_books/{addressBookId}/contacts` | Create an address book contact | `createContact` |
| DELETE | `/contact_center/address_books/{addressBookId}/contacts/{contactId}` | Delete an address book contact | `contactDelete` |
| GET | `/contact_center/address_books/{addressBookId}/contacts/{contactId}` | Get an address book contact | `getContact` |
| PATCH | `/contact_center/address_books/{addressBookId}/contacts/{contactId}` | Update an address book contact | `updateContact` |
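
Several templates above overlap: `/contact_center/address_books/units` also fits the shape of `/contact_center/address_books/{addressBookId}`. When mapping a concrete request path back to a row in this table, literal segments should win over placeholders. A minimal sketch, assuming "fewest placeholders wins" as the tie-break rule; the function name and the IDs are hypothetical, and this describes a client-side lookup, not Zoom's server routing.

```python
TEMPLATES = [
    "/contact_center/address_books/{addressBookId}",
    "/contact_center/address_books/units",
    "/contact_center/address_books/units/{unitId}",
    "/contact_center/address_books/{addressBookId}/contacts",
]


def match_template(path, templates):
    """Hypothetical helper: return (template, params) for the best match, or None."""
    parts = path.strip("/").split("/")
    best = None
    for template in templates:
        segments = template.strip("/").split("/")
        if len(segments) != len(parts):
            continue
        params = {}
        for segment, part in zip(segments, parts):
            if segment.startswith("{") and segment.endswith("}"):
                params[segment[1:-1]] = part  # a placeholder accepts any segment
            elif segment != part:
                break  # literal mismatch, try the next template
        else:
            # Assumption: the template with the fewest placeholders is preferred.
            if best is None or len(params) < len(best[1]):
                best = (template, params)
    return best


print(match_template("/contact_center/address_books/units", TEMPLATES))
# ('/contact_center/address_books/units', {})

# "ab-1" is a hypothetical address book ID.
print(match_template("/contact_center/address_books/ab-1", TEMPLATES))
# ('/contact_center/address_books/{addressBookId}', {'addressBookId': 'ab-1'})
```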

### Agent Statuses

| Method | Endpoint | Summary | Operation ID |
|--------|----------|---------|-------------|
| GET | `/contact_center/system_statuses` | List system statuses | `listSystemStatus` |
| POST | `/contact_center/system_statuses` | Create a system status | `createSystemStatus` |
| DELETE | `/contact_center/system_statuses/{statusId}` | Delete a system status | `deleteSystemStatus` |
| GET | `/contact_center/system_statuses/{statusId}` | Get a system status | `getAStatus` |
| PATCH | `/contact_center/system_statuses/{statusId}` | Update a system status | `updateSystemStatus` |

### Asset Library

| Method | Endpoint | Summary | Operation ID |
|--------|----------|---------|-------------|
| GET | `/contact_center/asset_library/assets` | List assets | `listAssets` |
| POST | `/contact_center/asset_library/assets` | Create an asset | `createAnAsset` |
| DELETE | `/contact_center/asset_library/assets/{assetId}` | Delete an asset | `deleteAnAsset` |
| GET | `/contact_center/asset_library/assets/{assetId}` | Get an asset | `getAnAsset` |
| PATCH | `/contact_center/asset_library/assets/{assetId}` | Update an asset | `updateAnAsset` |
| POST | `/contact_center/asset_library/assets/{assetId}/duplicate` | Duplicate an asset | `duplicateAnAsset` |
| DELETE | `/contact_center/asset_library/assets/{assetId}/items` | Delete asset items | `Deleteassetitems` |
| GET | `/contact_center/asset_library/categories` | List asset categories | `listAssetCategories` |
| POST | `/contact_center/asset_library/categories` | Create an asset category | `createAnAssetCategory` |
| DELETE | `/contact_center/asset_library/categories/{categoryId}` | Delete an asset category | `deleteAnAssetCategory` |
| GET | `/contact_center/asset_library/categories/{categoryId}` | Get an asset category | `getAnAssetCategory` |
| PATCH | `/contact_center/asset_library/categories/{categoryId}` | Update an asset category | `updateAnAssetCategory` |

### Call Control

| Method | Endpoint | Summary | Operation ID |
|--------|----------|---------|-------------|
| PUT | `/contact_center/engagements/{engagementId}/recording/{command}` | Control an engagement's recording | `engagementRecordingControl` |
| POST | `/contact_center/users/{userId}/commands` | Command control of a user | `userControl` |
| GET | `/contact_center/users/{userId}/devices` | List a user's devices | `Listuserdevices` |

### Campaigns

| Method | Endpoint | Summary | Operation ID |
|--------|----------|---------|-------------|
| GET | `/contact_center/outbound_campaign/campaigns` | List outbound campaigns | `listOutboundCampaigns` |
| POST | `/contact_center/outbound_campaign/campaigns` | Create an outbound campaign | `createOutboundCampaign` |
| DELETE | `/contact_center/outbound_campaign/campaigns/{campaignId}` | Delete an outbound campaign | `deleteOutboundCampaign` |
| GET | `/contact_center/outbound_campaign/campaigns/{campaignId}` | Get an outbound campaign | `getOutboundCampaign` |
| PATCH | `/contact_center/outbound_campaign/campaigns/{campaignId}` | Update an outbound campaign | `updateOutboundCampaign` |
| PATCH | `/contact_center/outbound_campaign/campaigns/{campaignId}/status` | Update an outbound campaign status | `Updateanoutboundcampaignstatus` |
| GET | `/contact_center/outbound_campaign/contact_lists` | List campaign contact lists | `listCampaignContactLists` |
| PATCH | `/contact_center/outbound_campaign/contact_lists` | Batch update campaign contact lists | `Batchupdatecampaigncontactlists` |
| POST | `/contact_center/outbound_campaign/contact_lists` | Create a campaign contact list | `createCampaignContactList` |
| DELETE | `/contact_center/outbound_campaign/contact_lists/{contactListId}` | Remove a campaign contact list | `deleteCampaignContactList` |
| GET | `/contact_center/outbound_campaign/contact_lists/{contactListId}` | Get a campaign contact list | `getCampaignContactList` |
| PATCH | `/contact_center/outbound_campaign/contact_lists/{contactListId}` | Update a campaign contact list | `updateCampaignContactList` |
| GET | `/contact_center/outbound_campaign/contact_lists/{contactListId}/contacts` | List a campaign contact list's contacts | `listCampaignContactListContacts` |
| PATCH | `/contact_center/outbound_campaign/contact_lists/{contactListId}/contacts` | Update a batch of contacts on a campaign contact list | `Updateabatchofcontactsonacampaigncontactlist` |
| POST | `/contact_center/outbound_campaign/contact_lists/{contactListId}/contacts` | Create a campaign contact list's contact | `createCampaignContactListContact` |
| DELETE | `/contact_center/outbound_campaign/contact_lists/{contactListId}/contacts/{contactId}` | Remove a campaign contact list's contact | `deleteCampaigncontactListContact` |
| GET | `/contact_center/outbound_campaign/contact_lists/{contactListId}/contacts/{contactId}` | Get a campaign contact list's contact | `getCampaignContactListContact` |
| PATCH | `/contact_center/outbound_campaign/contact_lists/{contactListId}/contacts/{contactId}` | Update a contact on a campaign contact list | `updateCampaignContactListContact` |
| DELETE | `/contact_center/outbound_campaign/dnc_lists/{dncListId}/phones` | Batch delete a campaign DNC list's phones | `batchDeleteCampaignDncListPhone` |
| GET | `/contact_center/outbound_campaign/dnc_lists/{dncListId}/phones` | List campaign DNC phone numbers | `listCampaignDncListPhones` |
| POST | `/contact_center/outbound_campaign/dnc_lists/{dncListId}/phones` | Batch create a campaign DNC list's phones | `batchCreateCampaignDncListPhones` |

### Dispositions

| Method | Endpoint | Summary | Operation ID |
|--------|----------|---------|-------------|
| GET | `/contact_center/dispositions` | List dispositions | `listDispositions` |
| POST | `/contact_center/dispositions` | Create a disposition | `createDisposition` |
| GET | `/contact_center/dispositions/sets` | List disposition sets | `listSets` |
| POST | `/contact_center/dispositions/sets` | Create a disposition set | `createSet` |
| DELETE | `/contact_center/dispositions/sets/{dispositionSetId}` | Delete a disposition set | `deleteSet` |
| GET | `/contact_center/dispositions/sets/{dispositionSetId}` | Get a disposition set | `getSet` |
| PATCH | `/contact_center/dispositions/sets/{dispositionSetId}` | Update a disposition set | `updateSet` |
| DELETE | `/contact_center/dispositions/{dispositionId}` | Delete a disposition | `deleteDisposition` |
| GET | `/contact_center/dispositions/{dispositionId}` | Get a disposition | `getDisposition` |
| PATCH | `/contact_center/dispositions/{dispositionId}` | Update a disposition | `updateDisposition` |

### Engagements

| Method | Endpoint | Summary | Operation ID |
|--------|----------|---------|-------------|
| POST | `/contact_center/engagement` | Start an engagement | `Startworkitemengagement` |
| GET | `/contact_center/engagements` | List engagements | `listEngagements` |
| GET | `/contact_center/engagements/{engagementId}` | Get an engagement | `getEngagement` |
| PATCH | `/contact_center/engagements/{engagementId}` | Update an engagement | `updateEngagement` |
| GET | `/contact_center/engagements/{engagementId}/attachments` | Get an engagement's attachments | `ListAttachments` |
| GET | `/contact_center/engagements/{engagementId}/events` | Get an engagement's events | `getEngagementEvents` |
| GET | `/contact_center/engagements/{engagementId}/recordings/status` | Poll an engagement recording's status | `EngagementRecordingStatus` |
| GET | `/contact_center/engagements/{engagementId}/survey` | Get an engagement's survey | `getEngagementSurvey` |

### Flows

| Method | Endpoint | Summary | Operation ID |
|--------|----------|---------|-------------|
| GET | `/contact_center/flows` | List flows | `listFlows` |
| POST | `/contact_center/flows` | Import a flow | `ImportFlow` |
| DELETE | `/contact_center/flows/{flowId}` | Delete a flow | `DeleteFlow` |
| GET | `/contact_center/flows/{flowId}` | Get a flow | `getAFlow` |
| PATCH | `/contact_center/flows/{flowId}` | Edit a flow | `EditFlow` |
| DELETE | `/contact_center/flows/{flowId}/entry_points` | Remove flow entry points | `RemoveFlowEntryPoints` |
| GET | `/contact_center/flows/{flowId}/entry_points` | List a flow's entry points | `ListFlowEntryPoints` |
| POST | `/contact_center/flows/{flowId}/entry_points` | Add flow entry points | `AddFlowEntryPoints` |
| GET | `/contact_center/flows/{flowId}/export` | Export a flow | `ExportFlow` |
| PUT | `/contact_center/flows/{flowId}/publish` | Publish a flow | `PublishFlow` |
| GET | `/contact_center/flows_entry_points` | List entry points | `ListentryPoints` |

### Inboxes

| Method | Endpoint | Summary | Operation ID |
|--------|----------|---------|-------------|
| DELETE | `/contact_center/inboxes` | Delete inboxes | `inboxesDelete` |
| GET | `/contact_center/inboxes` | List inboxes | `listInbox` |
| POST | `/contact_center/inboxes` | Create an inbox | `inboxCreate` |
| DELETE | `/contact_center/inboxes/messages` | Delete inbox messages | `inboxesMessagesDelete` |
| GET | `/contact_center/inboxes/messages` | List an account's inbox messages | `listInboxesMessages` |
| GET | `/contact_center/inboxes/{inboxId}` | Get an inbox | `getInbox` |
| PATCH | `/contact_center/inboxes/{inboxId}` | Update an inbox | `inboxUpdate` |
| PATCH | `/contact_center/inboxes/{inboxId}/email_notification` | Update an inbox email notification | `Updateaninboxemailnotification` |
| GET | `/contact_center/inboxes/{inboxId}/email_notifications` | Get inbox email notification list | `Getinboxemailnotificationlist` |
| DELETE | `/contact_center/inboxes/{inboxId}/messages` | Delete an inbox's messages | `inboxMessagesDelete` |
| GET | `/contact_center/inboxes/{inboxId}/messages` | List an inbox's messages | `listInboxMessages` |
| DELETE | `/contact_center/inboxes/{inboxId}/messages/{messageId}` | Delete an inbox message | `inboxMessageDelete` |
| DELETE | `/contact_center/inboxes/{inboxId}/queues` | Remove inbox access queues | `unassignInboxQueues` |
| GET | `/contact_center/inboxes/{inboxId}/queues` | Get inbox access queues | `listInboxQueues` |
| POST | `/contact_center/inboxes/{inboxId}/queues` | Assign inbox access queues | `assignInboxQueues` |
| DELETE | `/contact_center/inboxes/{inboxId}/users` | Unassign inbox access users | `unassignInboxUsers` |
| GET | `/contact_center/inboxes/{inboxId}/users` | Get an inbox's users | `listInboxUsers` |
| POST | `/contact_center/inboxes/{inboxId}/users` | Assign inbox access users | `assignInboxUsers` |

### Logs

| Method | Endpoint | Summary | Operation ID |
|--------|----------|---------|-------------|
| GET | `/contact_center/email/messages` | List email message history | `getEmailMessageHistory` |
| GET | `/contact_center/messaging/messages` | List message history | `getMessageHistory` |
| GET | `/contact_center/sms` | List SMS logs | `listSMS` |
| GET | `/contact_center/voice_calls` | List voice call logs | `listVoiceCall` |
| GET | `/contact_center/work_item/messages` | List work item message history | `getWorkItemMessageHistory` |

### Messaging

| Method | Endpoint | Summary | Operation ID |
|--------|----------|---------|-------------|
| POST | `/contact_center/messages` | Send a message | `SendaMessage` |

### Notes

| Method | Endpoint | Summary | Operation ID |
|--------|----------|---------|-------------|
| GET | `/contact_center/engagements/notes` | List notes | `notes` |
| GET | `/contact_center/engagements/{engagementId}/notes` | List engagement notes | `engagementNotes` |
| GET | `/contact_center/engagements/{engagementId}/notes/{noteId}` | Get a note | `getNote` |
| PATCH | `/contact_center/engagements/{engagementId}/notes/{noteId}` | Update a note | `noteUpdate` |

### Operating Hours

| Method | Endpoint | Summary | Operation ID |
|--------|----------|---------|-------------|
| GET | `/contact_center/business_hours` | List business hours | `listBusinessHours` |
| POST | `/contact_center/business_hours` | Create business hours | `businessHourCreate` |
| DELETE | `/contact_center/business_hours/{businessHourId}` | Delete business hours | `businessHourDelete` |
| GET | `/contact_center/business_hours/{businessHourId}` | Get business hours | `getABusinessHour` |
| PATCH | `/contact_center/business_hours/{businessHourId}` | Update business hours | `businessHourUpdate` |
| GET | `/contact_center/business_hours/{businessHourId}/flows` | List the business hours' flows | `listBusinessHourFlows` |
| GET | `/contact_center/business_hours/{businessHourId}/queues` | List the business hours' queues | `listBusinessHourQueues` |
| GET | `/contact_center/closures` | List closures | `listClosures` |
| POST | `/contact_center/closures` | Create a closure set | `closuresSetCreate` |
| DELETE | `/contact_center/closures/{closureSetId}` | Delete a closure set | `closureSetDelete` |
| GET | `/contact_center/closures/{closureSetId}` | Get a closure set | `getAClosureSet` |
| PATCH | `/contact_center/closures/{closureSetId}` | Update a closure set | `closureSetUpdate` |
| GET | `/contact_center/closures/{closureSetId}/flows` | List the closures' flows | `listClosureSetFlows` |
| GET | `/contact_center/closures/{closureSetId}/queues` | List the closures' queues | `listClosureSetQueues` |

### Queues

| Method | Endpoint | Summary | Operation ID |
|--------|----------|---------|-------------|
| GET | `/contact_center/queue_templates` | List queue templates | `Listqueuetemplates` |
| GET | `/contact_center/queue_templates/{queueTemplateId}` | Get a queue template | `getQueueTemplate` |
| GET | `/contact_center/queues` | List queues | `listQueues` |
| POST | `/contact_center/queues` | Create a queue | `queueCreate` |
| DELETE | `/contact_center/queues/batch` | Batch delete queues | `Batchdeletequeues` |
| POST | `/contact_center/queues/batch` | Batch create queues with a template | `Batchcreatequeueswithatemplate` |
| DELETE | `/contact_center/queues/{queueId}` | Delete a queue | `queueDelete` |
| GET | `/contact_center/queues/{queueId}` | Get a queue | `getAQueue` |
| PATCH | `/contact_center/queues/{queueId}` | Update a queue | `queueUpdate` |
| GET | `/contact_center/queues/{queueId}/agents` | List queue agents | `getQueueAgents` |
| POST | `/contact_center/queues/{queueId}/agents` | Assign queue agents | `assignQueueAgents` |
| DELETE | `/contact_center/queues/{queueId}/agents/{userId}` | Unassign a queue agent | `deleteQueueAgent` |
| PATCH | `/contact_center/queues/{queueId}/agents/{userId}` | Update a queue agent | `updateQueueAgent` |
| GET | `/contact_center/queues/{queueId}/dispositions` | List queue dispositions | `getQueueDispositions` |
| POST | `/contact_center/queues/{queueId}/dispositions` | Assign queue dispositions | `assignQueueDispositions` |
| GET | `/contact_center/queues/{queueId}/dispositions/sets` | List queue disposition sets | `getQueueDispositionSets` |
| POST | `/contact_center/queues/{queueId}/dispositions/sets` | Assign queue disposition sets | `assignQueueDispositionSets` |
| DELETE | `/contact_center/queues/{queueId}/dispositions/sets/{dispositionSetId}` | Unassign a queue disposition set | `deleteQueueDispositionSet` |
| DELETE | `/contact_center/queues/{queueId}/dispositions/{dispositionId}` | Unassign a queue disposition | `deleteQueueDisposition` |
| PATCH | `/contact_center/queues/{queueId}/interrupt` | Update a queue's interrupt settings | `updateQueueInterrupts` |
| DELETE | `/contact_center/queues/{queueId}/interrupt_menu` | Delete a queue's interrupt menu configuration | `deleteQueueInterruptMenu` |
| POST | `/contact_center/queues/{queueId}/interrupt_menu` | Assign a menu-based interrupt to a queue | `assignQueueMenuBasedInterrupt` |
| GET | `/contact_center/queues/{queueId}/operating_hours` | Get a queue's operating hours | `getAQueueOperatingHours` |
| PATCH | `/contact_center/queues/{queueId}/operating_hours` | Update a queue's operating hours | `QueueOperatingHoursUpdate` |
| DELETE | `/contact_center/queues/{queueId}/recordings` | Delete queue recordings | `deleteQueueRecordings` |
| GET | `/contact_center/queues/{queueId}/recordings` | List queue recordings | `listQueueRecordings` |
| DELETE | `/contact_center/queues/{queueId}/scheduled_callbacks/attendees/{attendeeId}` | Delete an attendee from a scheduled callback event | `Deleteascheduledcallbackforanattendee` |
| POST | `/contact_center/queues/{queueId}/scheduled_callbacks/events` | Schedule a callback on a queue | `Scheduleacallbackonaqueue` |
| GET | `/contact_center/queues/{queueId}/scheduled_callbacks/supportive_slots` | List a queue's scheduled callback availability | `Listqueuescheduledcallbacksavailability` |
| GET | `/contact_center/queues/{queueId}/supervisors` | List queue supervisors | `getQueueSupervisors` |
| POST | `/contact_center/queues/{queueId}/supervisors` | Assign queue supervisors | `assignQueueSupervisors` |
| DELETE | `/contact_center/queues/{queueId}/supervisors/{userId}` | Unassign a queue supervisor | `deleteQueueSupervisor` |
| DELETE | `/contact_center/queues/{queueId}/teams` | Unassign multiple teams in a queue | `batchDeleteQueueTeams` |
| POST | `/contact_center/queues/{queueId}/teams` | Assign queue teams | `assignQueueTeams` |
| DELETE | `/contact_center/queues/{queueId}/teams/{teamId}` | Unassign a queue team | `deleteQueueTeam` |

### Recordings

| Method | Endpoint | Summary | Operation ID |
|--------|----------|---------|-------------|
| DELETE | `/contact_center/engagements/{engagementId}/recordings` | Delete engagement recordings | `deleteEngagementRecordings` |
| GET | `/contact_center/engagements/{engagementId}/recordings` | List engagement recordings | `listEngagementRecordings` |
| GET | `/contact_center/recordings` | List recordings | `listRecordings` |
| DELETE | `/contact_center/recordings/{recordingId}` | Delete a recording | `deleteRecording` |

### Regions

| Method | Endpoint | Summary | Operation ID |
|--------|----------|---------|-------------|
| GET | `/contact_center/regions` | List regions | `ListRegions` |
| POST | `/contact_center/regions` | Create a region | `CreateARegion` |
| DELETE | `/contact_center/regions/{regionId}` | Delete a region | `DeleteARegion` |
| GET | `/contact_center/regions/{regionId}` | Get a region | `GetARegion` |
| PATCH | `/contact_center/regions/{regionId}` | Update a region | `UpdateARegion` |
| GET | `/contact_center/regions/{regionId}/users` | List a region's users | `ListRegion'sUsers` |
| POST | `/contact_center/regions/{regionId}/users` | Assign users to a region | `AssignUsersToARegion` |

### Reports V2(CX Analytics)

| Method | Endpoint | Summary | Operation ID |
|--------|----------|---------|-------------|
| GET | `/contact_center/analytics/dataset/historical/agent_performance` | List historical agent performance dataset data | `Listhistoricalagentperformancedatasetdata` |
| GET | `/contact_center/analytics/dataset/historical/agent_timecard` | List historical agent timecard dataset data | `Listhistoricalagenttimecarddatasetdata` |
| GET | `/contact_center/analytics/dataset/historical/disposition` | List historical disposition dataset data | `Listhistoricaldispositiondatasetdata` |
| GET | `/contact_center/analytics/dataset/historical/engagement` | List historical engagement dataset data | `Listengagementdatasetdata` |
| GET | `/contact_center/analytics/dataset/historical/expert_assist` | List historical expert assist dataset data | `Listexpertassistdatasetdata` |
| GET | `/contact_center/analytics/dataset/historical/flow_performance` | List historical flow performance dataset data | `Listhistoricalflowperformancedatasetdata` |
| GET | `/contact_center/analytics/dataset/historical/outbound_dialer_performance` | List historical outbound dialer performance dataset data | `Listhistoricaloutbounddialerperformancedatasetdata` |
| GET | `/contact_center/analytics/dataset/historical/queue_performance` | List historical queue performance dataset data | `Listhistoricalqueueperformancedatasetdata` |
| GET | `/contact_center/analytics/log/historical/engagement` | List historical engagement log data | `Listhistoricalengagementlogs` |
| GET | `/contact_center/analytics/log/historical/journey` | List historical Zoom Phone to Contact Center call journey data | `ListhistoricalZoomphonetozcccalljourneydata` |
| GET | `/contact_center/reports/operation_logs` | List operation logs | `listOperationLogs` |

### Reports(Legacy Reports)

| Method | Endpoint | Summary | Operation ID |
|--------|----------|---------|-------------|
| GET | `/contact_center/analytics/agents/leg_metrics` | List agent leg reports | `listAgentLegMetric` |
| GET | `/contact_center/analytics/agents/status_history` | List agent status history reports | `listAgentStatusHistory` |
| GET | `/contact_center/analytics/agents/time_sheets` | List agent time sheet reports | `listAgentTimeSheet` |
| GET | `/contact_center/analytics/historical/details/metrics` | List historical detail reports | `listHistoricalDetailMetric` |
| GET | `/contact_center/analytics/historical/queues/agents/metrics` | List historical agent reports by queue | `listQueueAgentsMetrics` |
| GET | `/contact_center/analytics/historical/queues/metrics` | List historical queue reports | `listHistoricalQueueMetric` |
| GET | `/contact_center/analytics/historical/queues/{queueId}/agents/metrics` | List a queue's historical agent reports | `listQueueAgentMetric` |

### Roles

| Method | Endpoint | Summary | Operation ID |
|--------|----------|---------|-------------|
| GET | `/contact_center/roles` | List roles | `listRoles` |
| POST | `/contact_center/roles` | Create a role | `createRole` |
| POST | `/contact_center/roles/duplicate` | Duplicate a role | `Duplicatearole` |
| DELETE | `/contact_center/roles/{roleId}` | Delete a role | `deleteRole` |
| GET | `/contact_center/roles/{roleId}` | Get a role | `getRole` |
| PATCH | `/contact_center/roles/{roleId}` | Update a role | `updateRole` |
| DELETE | `/contact_center/roles/{roleId}/privileges` | Delete role privileges | `Deleteroleprivileges` |
| GET | `/contact_center/roles/{roleId}/users` | List users of a role | `getRoleUsers` |
| POST | `/contact_center/roles/{roleId}/users` | Assign a role | `assignRoleUsers` |
| DELETE | `/contact_center/roles/{roleId}/users/{userId}` | Unassign a role | `deleteRoleUser` |

### Routing Profiles

| Method | Endpoint | Summary | Operation ID |
|--------|----------|---------|-------------|
| GET | `/contact_center/agent_routing_profiles` | List agent routing profiles | `Listagentroutingprofiles` |
| POST | `/contact_center/agent_routing_profiles` | Create an agent routing profile | `Createanagentroutingprofile` |
| DELETE | `/contact_center/agent_routing_profiles/{agentRoutingProfileId}` | Delete an agent routing profile | `Deleteanagentroutingprofile` |
| GET | `/contact_center/agent_routing_profiles/{agentRoutingProfileId}` | Get an agent routing profile | `getAgentRoutingProfile` |
| PATCH | `/contact_center/agent_routing_profiles/{agentRoutingProfileId}` | Update an agent routing profile's details | `Updateanagentroutingprofile'sdetails` |
| GET | `/contact_center/consumer_routing_profiles` | List consumer routing profiles | `Listconsumerroutingprofiles` |
| POST | `/contact_center/consumer_routing_profiles` | Create a consumer routing profile | `Createaconsumerroutingprofile` |
| DELETE | `/contact_center/consumer_routing_profiles/{consumerRoutingProfileId}` | Delete a consumer routing profile | `Deleteaconsumerroutingprofile` |
| GET | `/contact_center/consumer_routing_profiles/{consumerRoutingProfileId}` | Get a consumer routing profile | `Getaconsumerroutingprofile` |
| PATCH | `/contact_center/consumer_routing_profiles/{consumerRoutingProfileId}` | Update a consumer routing profile's details | `Updateaconsumerroutingprofile'sdetails` |

### Skills

| Method | Endpoint | Summary | Operation ID |
|--------|----------|---------|-------------|
| GET | `/contact_center/skills` | List skills | `listSkills` |
| POST | `/contact_center/skills` | Create a skill | `skillCreate` |
| GET | `/contact_center/skills/categories` | List skill categories | `listSkillCategory` |
| POST | `/contact_center/skills/categories` | Create a skill category | `SkillCategoryCreate` |
| DELETE | `/contact_center/skills/categories/{skillCategoryId}` | Delete a skill category | `SkillCategoryDelete` |
| GET | `/contact_center/skills/categories/{skillCategoryId}` | Get a skill category | `getSkillCategory` |
| PATCH | `/contact_center/skills/categories/{skillCategoryId}` | Update a skill category | `SkillCategoryUpdate` |
| DELETE | `/contact_center/skills/{skillId}` | Delete a skill | `skillDelete` |
| GET | `/contact_center/skills/{skillId}` | Get a skill | `getSkill` |
| PATCH | `/contact_center/skills/{skillId}` | Update a skill | `skillNameUpdate` |
| GET | `/contact_center/skills/{skillId}/users` | List users of a skill | `listSkillUsers` |

### SMS

| Method | Endpoint | Summary | Operation ID |
|--------|----------|---------|-------------|
| POST | `/contact_center/sms` | Send an SMS | `contactCenterSMS` |

### Teams

| Method | Endpoint | Summary | Operation ID |
|--------|----------|---------|-------------|
| GET | `/contact_center/teams` | List teams | `listTeams` |
| POST | `/contact_center/teams` | Create a team | `CreateTeam` |
| DELETE | `/contact_center/teams/{teamId}` | Delete a team | `deleteTeam` |
| GET | `/contact_center/teams/{teamId}` | Get a team | `getTeamDetail` |
| PATCH | `/contact_center/teams/{teamId}` | Update a team | `Updateateam` |
| DELETE | `/contact_center/teams/{teamId}/agents` | Unassign team agents | `unassignTeamAgents` |
| GET | `/contact_center/teams/{teamId}/agents` | List team agents | `listTeamAgents` |
| POST | `/contact_center/teams/{teamId}/agents` | Assign team agents | `assignTeamAgents` |
| GET | `/contact_center/teams/{teamId}/children` | List a team's child teams | `getTeamChildTeams` |
| PATCH | `/contact_center/teams/{teamId}/move` | Move a team | `moveTeam` |
| GET | `/contact_center/teams/{teamId}/parents` | List a team's parent teams | `getTeamParentTeams` |
| DELETE | `/contact_center/teams/{teamId}/supervisors` | Unassign team supervisors | `unassignTeamSupervisors` |
| GET | `/contact_center/teams/{teamId}/supervisors` | List team supervisors | `listTeamSupervisors` |
| POST | `/contact_center/teams/{teamId}/supervisors` | Assign team supervisors | `assignTeamSupervisors` |

### Users

| Method | Endpoint | Summary | Operation ID |
|--------|----------|---------|-------------|
| DELETE | `/contact_center/users` | Batch delete user profiles | `batchDeleteUsers` |
| GET | `/contact_center/users` | List users' profiles | `users` |
| PATCH | `/contact_center/users` | Batch update user profiles | `BatchUpdateUsers` |
| POST | `/contact_center/users` | Create a user's profile | `createUser` |
| POST | `/contact_center/users/batch` | Batch create user profiles | `BatchCreateUsers` |
| PATCH | `/contact_center/users/status` | Batch update user status | `Batchupdateuserstatus` |
| GET | `/contact_center/users/templates` | List user templates | `ListUserTemplates` |
| POST | `/contact_center/users/templates` | Create a user template | `createAUserTemplate` |
| DELETE | `/contact_center/users/templates/{templateId}` | Delete a user template | `deleteAUserTemplate` |
| GET | `/contact_center/users/templates/{templateId}` | Get a user template | `Getanusertemplate` |
| PATCH | `/contact_center/users/templates/{templateId}` | Update a user template | `updateAUserTemplate` |
| DELETE | `/contact_center/users/{userId}` | Delete a user's profile | `userDelete` |
| GET | `/contact_center/users/{userId}` | Get a user's profile | `userGet` |
| PATCH | `/contact_center/users/{userId}` | Update a user's profile | `userUpdate` |
| PATCH | `/contact_center/users/{userId}/opt_in_out_queues` | Batch opt in or opt out a user's queues | `BatchOptInOrOutUserQueues` |
| GET | `/contact_center/users/{userId}/queues` | List a user's queues | `listUserQueues` |
| DELETE | `/contact_center/users/{userId}/recordings` | Delete a user's recordings | `deleteUserRecordings` |
| GET | `/contact_center/users/{userId}/recordings` | List a user's recordings | `listUserRecordings` |
| GET | `/contact_center/users/{userId}/skills` | List a user's skills | `ListAUserSkills` |
| POST | `/contact_center/users/{userId}/skills` | Assign a user's skills | `assignSkills` |
| DELETE | `/contact_center/users/{userId}/skills/{skillId}` | Unassign a user's skill | `deleteASkill` |
| PATCH | `/contact_center/users/{userId}/status` | Update a user's status | `Updateauser'sstatus` |

### Variables

| Method | Endpoint | Summary | Operation ID |
|--------|----------|---------|-------------|
| GET | `/contact_center/variable_logs` | List variable logs | `listVariableLogs` |
| DELETE | `/contact_center/variable_logs/{variableLogId}` | Delete a variable log | `deleteVariableLog` |
| GET | `/contact_center/variable_logs/{variableLogId}` | Get a variable log | `getVariableLog` |
| GET | `/contact_center/variables` | List variables | `variables` |
| POST | `/contact_center/variables` | Create a variable | `createVariable` |
| GET | `/contact_center/variables/groups` | List variable groups | `listVariableGroups` |
| POST | `/contact_center/variables/groups` | Create a variable group | `createVariableGroup` |
| DELETE | `/contact_center/variables/groups/{variableGroupId}` | Delete a variable group | `DeleteGroup` |
| GET | `/contact_center/variables/groups/{variableGroupId}` | Get a variable group | `getAVariableGroup` |
| PATCH | `/contact_center/variables/groups/{variableGroupId}` | Update a variable group | `updateVariableGroup` |
| DELETE | `/contact_center/variables/{variableId}` | Delete a variable | `variableDelete` |
| GET | `/contact_center/variables/{variableId}` | Get a variable | `variableGet` |
| PATCH | `/contact_center/variables/{variableId}` | Update a variable | `variableUpdate` |
