# Zoom Conference Room Connector API

Authoritative endpoint inventory for the Conference Room Connector (CRC) API. This file mirrors the official Zoom API Hub OpenAPI document for this product area.

## Canonical Source

- OpenAPI JSON: https://developers.zoom.us/api-hub/crc/methods/endpoints.json
- Base URL: `https://api.zoom.us/v2`
- Authentication details: [authentication.md](authentication.md)
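
Every path in this file is relative to the base URL, and `{...}` segments must be filled in by the caller. A minimal sketch of that step, assuming an OAuth access token sent as a `Bearer` header (confirm against [authentication.md](authentication.md)); `build_request`, `ACCESS_TOKEN`, and `example-id` are hypothetical names, and the request is built but not sent.

```python
from urllib.parse import quote
from urllib.request import Request

BASE_URL = "https://api.zoom.us/v2"


def build_request(method, template, token, **params):
    """Hypothetical helper: expand a path template into an unsent request."""
    # Percent-encode each value so it stays inside a single path segment.
    encoded = {name: quote(str(value), safe="") for name, value in params.items()}
    url = BASE_URL + template.format(**encoded)
    # Assumption: the access token is sent as a Bearer header.
    return Request(url, method=method, headers={"Authorization": f"Bearer {token}"})


# "ACCESS_TOKEN" and "example-id" are placeholders, not real values.
req = build_request(
    "GET", "/crc/api_connectors/{connectorId}", "ACCESS_TOKEN", connectorId="example-id"
)
print(req.get_method(), req.full_url)
# GET https://api.zoom.us/v2/crc/api_connectors/example-id
```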

## Notes

- Endpoint methods and paths below are generated from the official Zoom API Hub `paths` object.
- Scopes are defined per operation, and many operations use granular scope names. Check the operation's API Hub page for the exact scopes before implementing a call.
- Use this file for endpoint discovery and inventory. Use `../examples/` for orchestration patterns, not as the canonical source of path names.
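
One way to flatten a `paths` object into inventory rows, for example to compare this file with a fresh download of the OpenAPI JSON. This is a sketch rather than the generator used for this file: it assumes the standard OpenAPI `tags`, `summary`, and `operationId` fields, `inventory` is a hypothetical helper, and `SAMPLE` is a hand-written stand-in for the real document.

```python
# Keys of an OpenAPI path item that describe operations.
HTTP_METHODS = {"get", "put", "post", "delete", "options", "head", "patch", "trace"}


def inventory(spec):
    """Hypothetical helper: return (tag, method, path, summary, operationId) rows."""
    rows = []
    for path, item in spec["paths"].items():
        for method, op in item.items():
            if method not in HTTP_METHODS:
                continue  # Skip shared keys such as "parameters".
            for tag in op.get("tags", ["Untagged"]):
                rows.append((tag, method.upper(), path,
                             op.get("summary", ""), op.get("operationId", "")))
    # Sort by tag, then path, then method.
    return sorted(rows, key=lambda row: (row[0], row[2], row[1]))


# Hand-written stand-in for the downloaded JSON (assumed standard OpenAPI layout).
SAMPLE = {
    "paths": {
        "/crc/room_templates": {
            "post": {"tags": ["Room Template"], "summary": "Create a Room Template",
                     "operationId": "CreateaRoomTemplate"},
            "get": {"tags": ["Room Template"], "summary": "List Room Templates",
                    "operationId": "ListRoomTemplates"},
        }
    }
}

for tag, method, path, summary, op_id in inventory(SAMPLE):
    print(f"| {method} | `{path}` | {summary} | `{op_id}` |")
```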

## Coverage

| Metric | Value |
|--------|-------|
| Endpoint operations | 20 |
| Path templates | 9 |
| Tags | 5 |

## Tag Index

| Tag | Operations |
|-----|------------|
| Account | 2 |
| Api Connector | 7 |
| Cisco/Polycom Rooms | 5 |
| Participant | 1 |
| Room Template | 5 |
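
The per-tag counts should sum to the operation total under Coverage, and each path template counts once no matter how many methods it exposes. A small consistency check, as a sketch: the tags, paths, and methods are copied from this file, while the `ENDPOINTS` layout and variable names are hypothetical.

```python
# Hypothetical layout: tag -> path template -> methods, copied from this file.
ENDPOINTS = {
    "Account": {"/crc/managed_rooms/account_setting": ["GET", "PATCH"]},
    "Api Connector": {
        "/crc/api_connectors": ["GET", "POST"],
        "/crc/api_connectors/{connectorId}": ["DELETE", "GET", "PATCH"],
        "/crc/api_connectors/{connectorId}/private_key": ["GET", "PATCH"],
    },
    "Cisco/Polycom Rooms": {
        "/crc/managed_rooms": ["GET", "POST"],
        "/crc/managed_rooms/{deviceId}": ["DELETE", "GET", "PATCH"],
    },
    "Participant": {"/crc/participant_identifier_code": ["GET"]},
    "Room Template": {
        "/crc/room_templates": ["GET", "POST"],
        "/crc/room_templates/{templateId}": ["DELETE", "GET", "PATCH"],
    },
}

# One operation per (path, method) pair.
per_tag = {tag: sum(len(methods) for methods in paths.values())
           for tag, paths in ENDPOINTS.items()}
# A set keeps each path template once.
templates = {path for paths in ENDPOINTS.values() for path in paths}

print(sum(per_tag.values()), len(templates), len(ENDPOINTS))  # 20 9 5
```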

## Endpoints by Tag

### Account

| Method | Endpoint | Summary | Operation ID |
|--------|----------|---------|-------------|
| GET | `/crc/managed_rooms/account_setting` | Get Cisco/Polycom Room Account Setting | `getCiscoPolycomRoomAccountSetting` |
| PATCH | `/crc/managed_rooms/account_setting` | Update Cisco/Polycom Room Account Setting | `UpdateCiscoPolycomRoomAccountSetting` |

### Api Connector

| Method | Endpoint | Summary | Operation ID |
|--------|----------|---------|-------------|
| GET | `/crc/api_connectors` | List API Connectors | `GetListAPIConnectors` |
| POST | `/crc/api_connectors` | Create an API Connector | `CreateAPIConnector` |
| DELETE | `/crc/api_connectors/{connectorId}` | Delete an API Connector | `DeleteAPIConnector` |
| GET | `/crc/api_connectors/{connectorId}` | Get an API Connector | `GetAPIConnector` |
| PATCH | `/crc/api_connectors/{connectorId}` | Update an API Connector | `UpdateAPIConnector` |
| GET | `/crc/api_connectors/{connectorId}/private_key` | Get an API Connector's private key | `GetanAPIConnector'sprivatekey` |
| PATCH | `/crc/api_connectors/{connectorId}/private_key` | Update an API Connector's private key | `UpdateAPIConnectorPrivateKey` |
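
`GetanAPIConnector'sprivatekey` contains an apostrophe, so it cannot be used directly as a function name in most languages. A sketch of one way to derive safe names when generating a client from these IDs; `to_identifier`, `identifier_map`, and the `op_` prefix are hypothetical conventions, not part of the Zoom API.

```python
import re


def to_identifier(operation_id):
    """Hypothetical helper: drop characters that are not valid in an identifier."""
    name = re.sub(r"[^0-9A-Za-z_]", "", operation_id)
    # Identifiers cannot be empty or start with a digit; "op_" is an arbitrary prefix.
    if not name or name[0].isdigit():
        name = "op_" + name
    return name


def identifier_map(operation_ids):
    """Hypothetical helper: map safe names back to the original IDs."""
    mapping = {}
    for operation_id in operation_ids:
        name = to_identifier(operation_id)
        # Fail loudly if two different IDs collapse to the same name.
        if mapping.setdefault(name, operation_id) != operation_id:
            raise ValueError(f"name collision on {name!r}")
    return mapping


names = identifier_map(["GetAPIConnector", "GetanAPIConnector'sprivatekey"])
print(sorted(names))  # ['GetAPIConnector', 'GetanAPIConnectorsprivatekey']
```

Keeping the reverse map means the original ID is still available for lookups in the OpenAPI document.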

### Cisco/Polycom Rooms

| Method | Endpoint | Summary | Operation ID |
|--------|----------|---------|-------------|
| GET | `/crc/managed_rooms` | List Managed Rooms | `ListManagedRooms` |
| POST | `/crc/managed_rooms` | Create a Managed Room | `CreateaManagedRoom` |
| DELETE | `/crc/managed_rooms/{deviceId}` | Delete a managed room | `Deleteamanagedroom` |
| GET | `/crc/managed_rooms/{deviceId}` | Get a Managed Room | `GetaManagedRoom` |
| PATCH | `/crc/managed_rooms/{deviceId}` | Update a Managed Room | `UpdateaManagedRoom` |
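
The literal path `/crc/managed_rooms/account_setting` (Account tag) also fits the `/crc/managed_rooms/{deviceId}` template. OpenAPI matches concrete paths before templated ones, so a mock server or request classifier should do the same. A minimal sketch under that rule; `to_pattern`, `match`, and `example-device` are hypothetical names.

```python
import re

TEMPLATES = [
    "/crc/managed_rooms",
    "/crc/managed_rooms/{deviceId}",
    "/crc/managed_rooms/account_setting",
]


def to_pattern(template):
    """Hypothetical helper: turn {name} segments into named regex groups."""
    # re.split with one capture group alternates literal text and parameter names.
    parts = re.split(r"\{(\w+)\}", template)
    return "".join(re.escape(part) if i % 2 == 0 else f"(?P<{part}>[^/]+)"
                   for i, part in enumerate(parts))


def match(path):
    """Hypothetical helper: return (template, params), or None if nothing fits."""
    # Templates with fewer parameters are tried first, so literal paths win.
    for template in sorted(TEMPLATES, key=lambda t: t.count("{")):
        found = re.fullmatch(to_pattern(template), path)
        if found:
            return template, found.groupdict()
    return None


print(match("/crc/managed_rooms/account_setting"))
# ('/crc/managed_rooms/account_setting', {})
print(match("/crc/managed_rooms/example-device"))  # placeholder device ID
# ('/crc/managed_rooms/{deviceId}', {'deviceId': 'example-device'})
```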

### Participant

| Method | Endpoint | Summary | Operation ID |
|--------|----------|---------|-------------|
| GET | `/crc/participant_identifier_code` | Get participant identifier code | `get_participant_identifier_code` |
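
A minimal sketch of calling this endpoint with a `Bearer` token and parsing the JSON response. The function name reuses the operation ID; the `opener` argument, `fake_opener`, and the `example_field` payload are hypothetical and exist so the sketch runs offline.

```python
import io
import json
from urllib.error import HTTPError
from urllib.request import Request, urlopen

URL = "https://api.zoom.us/v2/crc/participant_identifier_code"


def get_participant_identifier_code(token, opener=urlopen):
    """Return the parsed response body without assuming its fields."""
    # Send the access token as a Bearer token.
    req = Request(URL, headers={"Authorization": f"Bearer {token}"})
    try:
        with opener(req, timeout=10) as resp:
            return json.load(resp)
    except HTTPError as err:
        # Report the status code without echoing the token.
        raise RuntimeError(f"GET {URL} failed with HTTP {err.code}") from err


def fake_opener(req, timeout):
    """Hypothetical stand-in for urlopen; the payload is not a real response."""
    return io.BytesIO(b'{"example_field": "example_value"}')


result = get_participant_identifier_code("ACCESS_TOKEN", opener=fake_opener)
print(result)  # {'example_field': 'example_value'}
```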

### Room Template

| Method | Endpoint | Summary | Operation ID |
|--------|----------|---------|-------------|
| GET | `/crc/room_templates` | List Room Templates | `ListRoomTemplates` |
| POST | `/crc/room_templates` | Create a Room Template | `CreateaRoomTemplate` |
| DELETE | `/crc/room_templates/{templateId}` | Delete a room template | `Deletearoomtemplate` |
| GET | `/crc/room_templates/{templateId}` | Get a Room Template | `GetaRoomTemplate` |
| PATCH | `/crc/room_templates/{templateId}` | Update a Room Template | `UpdateaRoomTemplate` |
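
Room templates, managed rooms, and API connectors share the same shape: GET and POST on the collection, and GET, PATCH, and DELETE on a single item. A sketch of one wrapper covering that shape; `CrudResource`, the `send(method, path, body)` callable, and the example ID and field are hypothetical, and request bodies should follow the API Hub schemas.

```python
from urllib.parse import quote


class CrudResource:
    """Hypothetical wrapper for a collection path and its item path."""

    def __init__(self, collection, send):
        self.collection = collection
        # Assumption: `send(method, path, body)` handles base URL, auth, and JSON.
        self.send = send

    def _item(self, item_id):
        # Encode the ID so it stays inside a single path segment.
        return f"{self.collection}/{quote(str(item_id), safe='')}"

    def list(self):
        return self.send("GET", self.collection, None)

    def create(self, body):
        return self.send("POST", self.collection, body)

    def get(self, item_id):
        return self.send("GET", self._item(item_id), None)

    def update(self, item_id, body):
        return self.send("PATCH", self._item(item_id), body)

    def delete(self, item_id):
        return self.send("DELETE", self._item(item_id), None)


# Offline stand-in for `send` that echoes the call instead of performing it.
templates = CrudResource("/crc/room_templates", lambda m, p, b: (m, p, b))
print(templates.update("example-id", {"example_field": 1}))  # placeholder ID and field
# ('PATCH', '/crc/room_templates/example-id', {'example_field': 1})
```

Passing `/crc/managed_rooms` or `/crc/api_connectors` as the collection covers the matching operations under those tags; the `private_key` and `account_setting` paths need their own calls.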
