# Zoom REST API Environment Variables

## Standard `.env` keys

| Variable | Required | Used for | Where to find |
| --- | --- | --- | --- |
| `ZOOM_CLIENT_ID` | Yes | OAuth app identity for API access | Zoom Marketplace -> OAuth app -> App Credentials |
| `ZOOM_CLIENT_SECRET` | Yes | OAuth app secret | Zoom Marketplace -> OAuth app -> App Credentials |
| `ZOOM_ACCOUNT_ID` | Server-to-Server (S2S) OAuth only | Account credentials token grant | Zoom Marketplace -> Server-to-Server OAuth app -> App Credentials |
| `ZOOM_REDIRECT_URI` | User OAuth only | Authorization callback URL | Zoom Marketplace -> OAuth redirect URL / allow list |
| `ZOOM_WEBHOOK_SECRET` | If receiving events | Signature validation for webhook events | Zoom Marketplace -> Event Subscriptions -> Secret Token |
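
The `Required` column can be turned into a startup check so a misconfigured service fails early. This is a minimal sketch: the variable names come from the table, while `missing_keys` and the mode labels `"s2s"` and `"user"` are hypothetical names chosen for illustration.

```python
import os
from collections.abc import Mapping

# Needed in every mode.
BASE_KEYS = ("ZOOM_CLIENT_ID", "ZOOM_CLIENT_SECRET")

# Hypothetical mode labels mapped to their mode-specific keys.
MODE_KEYS = {
    "s2s": ("ZOOM_ACCOUNT_ID",),
    "user": ("ZOOM_REDIRECT_URI",),
}


def missing_keys(env: Mapping[str, str], mode: str, webhooks: bool = False) -> list[str]:
    """Hypothetical helper: list required keys that are unset or empty."""
    required = [*BASE_KEYS, *MODE_KEYS[mode]]
    if webhooks:
        # Only needed when the app receives events.
        required.append("ZOOM_WEBHOOK_SECRET")
    return [key for key in required if not env.get(key)]


if __name__ == "__main__":
    missing = missing_keys(os.environ, "s2s", webhooks=True)
    if missing:
        # Report key names only, never their values.
        print("Missing environment variables:", ", ".join(missing))
```

Empty strings count as missing, which catches placeholder lines such as `ZOOM_ACCOUNT_ID=` left in a `.env` file.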

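To show where `ZOOM_WEBHOOK_SECRET` fits, here is a sketch of HMAC-SHA256 signature validation. It assumes the `x-zm-signature` and `x-zm-request-timestamp` headers and the `v0:{timestamp}:{body}` message format; confirm these against the current Zoom webhook docs. `verify_webhook_signature` is a hypothetical helper name.

```python
import hashlib
import hmac


def verify_webhook_signature(secret: str, timestamp: str, raw_body: bytes, signature: str) -> bool:
    """Hypothetical helper: check a webhook signature against the secret token.

    timestamp: assumed to come from the x-zm-request-timestamp header.
    signature: assumed to come from the x-zm-signature header.
    """
    # Assumption: the signed message is "v0:{timestamp}:{body}".
    message = b"v0:" + timestamp.encode() + b":" + raw_body
    digest = hmac.new(secret.encode(), message, hashlib.sha256).hexdigest()
    # Assumption: the header value is the hex digest prefixed with "v0=".
    expected = f"v0={digest}"
    # Constant-time comparison avoids leaking how many characters matched.
    return hmac.compare_digest(expected.encode(), signature.encode())
```

Pass the raw request bytes rather than re-serialized JSON, since any change in whitespace or key order changes the digest.
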
## Runtime-only values

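- `ZOOM_ACCESS_TOKEN`: short-lived bearer token issued by the OAuth token exchange.
- `ZOOM_REFRESH_TOKEN`: issued in user OAuth mode and used to obtain a new access token.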
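
Because these values are issued at runtime and the access token expires, one option is to keep them in a small in-memory object instead of the `.env` file. This sketch assumes a standard OAuth 2.0 token response (`access_token`, `expires_in` in seconds, optional `refresh_token`); `TokenSet` and the 60-second safety margin are hypothetical choices.

```python
import time
from dataclasses import dataclass, field
from typing import Optional


@dataclass
class TokenSet:
    """Hypothetical holder for runtime-only token values."""

    # repr=False keeps the tokens out of logs that print this object.
    access_token: str = field(repr=False)
    expires_at: float
    refresh_token: Optional[str] = field(default=None, repr=False)

    @classmethod
    def from_response(cls, payload: dict, now: Optional[float] = None) -> "TokenSet":
        # Assumption: payload uses standard OAuth 2.0 token response fields.
        issued_at = time.time() if now is None else now
        return cls(
            access_token=payload["access_token"],
            expires_at=issued_at + payload["expires_in"],
            refresh_token=payload.get("refresh_token"),
        )

    def needs_renewal(self, now: Optional[float] = None, margin: float = 60.0) -> bool:
        # Renew slightly early (hypothetical 60 s margin) to avoid mid-request expiry.
        current = time.time() if now is None else now
        return current >= self.expires_at - margin
```

Call `needs_renewal()` before each API request and replace the whole `TokenSet` with the new response, so a newly issued refresh token is not lost.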

## Notes

- Use `ZOOM_ACCOUNT_ID` for server-to-server integrations.
- User-level integrations require the authorization code flow and `ZOOM_REDIRECT_URI`.
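
The two modes differ mainly in the grant parameters sent to the token endpoint. This minimal sketch builds (but does not send) each request. The endpoint `https://zoom.us/oauth/token`, HTTP Basic client authentication, and the `account_credentials` grant type are assumptions to verify against the Zoom OAuth docs; `build_token_request` is a hypothetical helper.

```python
import base64
from collections.abc import Mapping
from typing import Optional
from urllib.parse import urlencode
from urllib.request import Request

TOKEN_URL = "https://zoom.us/oauth/token"  # Assumed token endpoint.


def build_token_request(env: Mapping[str, str], code: Optional[str] = None) -> Request:
    """Hypothetical helper: user OAuth if `code` is given, otherwise S2S OAuth."""
    if code is not None:
        # User-level: exchange the authorization code received at the callback URL.
        form = {
            "grant_type": "authorization_code",
            "code": code,
            "redirect_uri": env["ZOOM_REDIRECT_URI"],
        }
    else:
        # Server-to-server: assumed grant type and parameter name.
        form = {
            "grant_type": "account_credentials",
            "account_id": env["ZOOM_ACCOUNT_ID"],
        }

    # Assumption: the client authenticates with Basic base64(client_id:client_secret).
    credentials = f"{env['ZOOM_CLIENT_ID']}:{env['ZOOM_CLIENT_SECRET']}"
    basic = base64.b64encode(credentials.encode()).decode()
    return Request(
        TOKEN_URL,
        data=urlencode(form).encode(),
        headers={
            "Authorization": f"Basic {basic}",
            "Content-Type": "application/x-www-form-urlencoded",
        },
        method="POST",
    )
```

To send it, pass the result to `urllib.request.urlopen`, for example `urlopen(build_token_request(os.environ))` after importing `os` and `urlopen`.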
