# Zoom Events API

Authoritative endpoint inventory for Events. This file mirrors the official Zoom API Hub OpenAPI document for this product area.

## Canonical Source

- OpenAPI JSON: https://developers.zoom.us/api-hub/events/methods/endpoints.json
- Base URL: `https://api.zoom.us/v2`
- Authentication details: [authentication.md](authentication.md)
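
Each endpoint in this file is a path template relative to the base URL. A minimal sketch of turning a template into a request, assuming an OAuth access token sent as a `Bearer` header (confirm against [authentication.md](authentication.md)). The helper name `build_request`, the token, and the IDs are hypothetical.

```python
import re
from urllib.parse import quote
from urllib.request import Request

BASE_URL = "https://api.zoom.us/v2"


def build_request(method, template, token, **path_params):
    """Hypothetical helper: fill {placeholders} and build (not send) a request."""

    def fill(match):
        # A missing parameter raises KeyError instead of producing a bad URL.
        # safe="" also percent-encodes "/" so an ID cannot add path segments.
        return quote(str(path_params[match.group(1)]), safe="")

    path = re.sub(r"\{(\w+)\}", fill, template)
    # Assumption: OAuth bearer-token authentication.
    headers = {"Authorization": f"Bearer {token}"}
    return Request(BASE_URL + path, method=method, headers=headers)


# Hypothetical IDs and token, for illustration only.
req = build_request(
    "GET",
    "/zoom_events/events/{eventId}/sessions/{sessionId}",
    "ACCESS_TOKEN",
    eventId="evt1",
    sessionId="ses1",
)
```

Pass `req` to `urllib.request.urlopen` to send it.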

## Notes

- Endpoint methods and paths below are generated from the official Zoom API Hub `paths` object.
- Scopes are defined per operation and often use granular scope names. Check the API Hub operation page for the exact scopes before implementing a call.
- Use this file for endpoint discovery and inventory. Use `../examples/` for orchestration patterns, not as the canonical source of path names.
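
A minimal sketch of reading rows like the ones in this file from the `paths` object, assuming the document follows the standard OpenAPI layout (`tags`, `summary`, `operationId`, and `security` on each operation). Whether Zoom lists scopes under `security` is an assumption. The function name, security scheme name, and scope in the sample are hypothetical.

```python
HTTP_METHODS = {"get", "put", "post", "delete", "options", "head", "patch", "trace"}


def list_operations(spec):
    """Hypothetical helper: flatten an OpenAPI `paths` object into rows."""
    rows = []
    for path, item in spec.get("paths", {}).items():
        for method, op in item.items():
            # Path items can also hold non-operation keys such as "parameters".
            if method not in HTTP_METHODS:
                continue
            # Assumption: scopes appear in the operation's `security` list.
            scopes = sorted(
                {s for req in op.get("security", []) for names in req.values() for s in names}
            )
            rows.append({
                "tags": op.get("tags", []),
                "method": method.upper(),
                "path": path,
                "summary": op.get("summary", ""),
                "operation_id": op.get("operationId", ""),
                "scopes": scopes,
            })
    return rows


# Hand-written sample; the scheme and scope names are placeholders.
sample = {"paths": {"/zoom_events/hubs": {
    "parameters": [],
    "get": {
        "tags": ["Hubs"],
        "summary": "List hubs",
        "operationId": "getHubList",
        "security": [{"example_oauth": ["example:scope"]}],
    },
}}}
rows = list_operations(sample)
```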

## Coverage

| Metric | Value |
|--------|-------|
| Endpoint operations | 90 |
| Path templates | 52 |
| Tags | 17 |
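
Operations outnumber path templates because one path can serve several HTTP methods (for example, `GET` and `POST` on `/zoom_events/events`). A minimal sketch of computing the three metrics, assuming a standard OpenAPI layout; the function name and the sample are hypothetical.

```python
HTTP_METHODS = {"get", "put", "post", "delete", "options", "head", "patch", "trace"}


def coverage(spec):
    """Hypothetical helper: count operations, path templates, and distinct tags."""
    paths = spec.get("paths", {})
    # One operation per (path, HTTP method) pair.
    ops = [op for item in paths.values() for m, op in item.items() if m in HTTP_METHODS]
    tags = {tag for op in ops for tag in op.get("tags", [])}
    return {"operations": len(ops), "path_templates": len(paths), "tags": len(tags)}


# Hand-written sample: two paths carrying three operations.
sample = {"paths": {
    "/zoom_events/events": {"get": {"tags": ["Events"]}, "post": {"tags": ["Events"]}},
    "/zoom_events/hubs": {"get": {"tags": ["Hubs"]}},
}}
metrics = coverage(sample)  # {'operations': 3, 'path_templates': 2, 'tags': 2}
```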

## Tag Index

| Tag | Operations |
|-----|------------|
| Attendee Actions | 4 |
| Co Editors | 2 |
| Emails | 2 |
| Event Access | 5 |
| Events | 6 |
| Exhibitors | 6 |
| Files | 3 |
| Hubs | 5 |
| Registrants | 2 |
| Reports | 7 |
| Sessions | 15 |
| Speakers | 5 |
| Ticket Types | 8 |
| Tickets | 5 |
| Video On-Demand | 9 |
| Video On-Demand Registrations | 4 |
| Videos | 2 |
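
The per-tag counts sum to the 90 operations and 17 tags listed under Coverage. A minimal sketch of using them to detect drift from the upstream document, assuming you have already counted operations per tag from a fresh download; the function name `tag_drift` is hypothetical.

```python
# Counts copied from the Tag Index table.
DOCUMENTED = {
    "Attendee Actions": 4, "Co Editors": 2, "Emails": 2, "Event Access": 5,
    "Events": 6, "Exhibitors": 6, "Files": 3, "Hubs": 5, "Registrants": 2,
    "Reports": 7, "Sessions": 15, "Speakers": 5, "Ticket Types": 8,
    "Tickets": 5, "Video On-Demand": 9, "Video On-Demand Registrations": 4,
    "Videos": 2,
}


def tag_drift(observed):
    """Hypothetical helper: map each mismatched tag to (documented, observed)."""
    return {
        tag: (DOCUMENTED.get(tag, 0), observed.get(tag, 0))
        # The union catches tags added or removed upstream.
        for tag in DOCUMENTED.keys() | observed.keys()
        if DOCUMENTED.get(tag, 0) != observed.get(tag, 0)
    }


total_operations = sum(DOCUMENTED.values())  # 90
```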

## Endpoints by Tag

### Attendee Actions

| Method | Endpoint | Summary | Operation ID |
|--------|----------|---------|-------------|
| GET | `/zoom_events/events/{eventId}/attendee_action` | List event attendee actions | `ListEventAttendeeActions` |
| PATCH | `/zoom_events/events/{eventId}/attendee_action` | Update event attendee actions | `UpdateEventAttendeeActions` |
| GET | `/zoom_events/events/{eventId}/sessions/{sessionId}/attendee_action` | List session attendee actions | `ListSessionAttendeeActions` |
| PATCH | `/zoom_events/events/{eventId}/sessions/{sessionId}/attendee_action` | Update session attendee actions | `UpdateSessionAttendeeActions` |

### Co Editors

| Method | Endpoint | Summary | Operation ID |
|--------|----------|---------|-------------|
| GET | `/zoom_events/events/{eventId}/coeditors` | List co-editors | `getCoEditors` |
| PATCH | `/zoom_events/events/{eventId}/coeditors` | Add or remove event co-editors | `coeditoractions` |

### Emails

| Method | Endpoint | Summary | Operation ID |
|--------|----------|---------|-------------|
| GET | `/zoom_events/events/{eventId}/email_types` | List event email types | `listEmailTypes` |
| GET | `/zoom_events/events/{eventId}/email_types/{emailTypeId}/send_status` | List event emails sent status | `listEmailSentStatuses` |

### Event Access

| Method | Endpoint | Summary | Operation ID |
|--------|----------|---------|-------------|
| GET | `/zoom_events/events/{eventId}/access_links` | List event access links | `getEventAccessLinks` |
| POST | `/zoom_events/events/{eventId}/access_links` | Create event access link | `createEventAccessLink` |
| DELETE | `/zoom_events/events/{eventId}/access_links/{accessLinkId}` | Delete event access link | `deleteEventAccessLink` |
| GET | `/zoom_events/events/{eventId}/access_links/{accessLinkId}` | Get event access link | `GetEventAccessLink` |
| PATCH | `/zoom_events/events/{eventId}/access_links/{accessLinkId}` | Update event access | `updateEventAccess` |

### Events

| Method | Endpoint | Summary | Operation ID |
|--------|----------|---------|-------------|
| GET | `/zoom_events/events` | List events | `getEvents` |
| POST | `/zoom_events/events` | Create an event | `createEvent` |
| DELETE | `/zoom_events/events/{eventId}` | Delete an event | `deleteEvent` |
| GET | `/zoom_events/events/{eventId}` | Get an event | `getEventInfo` |
| PATCH | `/zoom_events/events/{eventId}` | Update an event | `updateEvent` |
| POST | `/zoom_events/events/{eventId}/event_actions` | Event actions | `EventActions` |
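
List operations such as `getEvents` may return results in pages. A minimal sketch, assuming token-based pagination with `page_size` and `next_page_token` and a response array named `events`; these names are assumptions, and the operation may require other query parameters, so check the API Hub page. `fetch_json` is a hypothetical callable that performs the authenticated GET and returns the decoded body.

```python
def iter_events(fetch_json, page_size=30, **query):
    """Yield events from GET /zoom_events/events across all pages."""
    # Assumption: `page_size` and `next_page_token` are the paging parameters.
    params = {"page_size": page_size, **query}
    while True:
        page = fetch_json("/zoom_events/events", params)
        # Assumption: the response array is named `events`.
        yield from page.get("events", [])
        token = page.get("next_page_token")
        if not token:  # A missing or empty token marks the last page.
            return
        params = {**params, "next_page_token": token}


# Hypothetical stand-in for the HTTP call, returning two canned pages.
def fake_fetch(path, params):
    if params.get("next_page_token") == "p2":
        return {"events": ["c"], "next_page_token": ""}
    return {"events": ["a", "b"], "next_page_token": "p2"}


events = list(iter_events(fake_fetch))  # ['a', 'b', 'c']
```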

### Exhibitors

| Method | Endpoint | Summary | Operation ID |
|--------|----------|---------|-------------|
| GET | `/zoom_events/events/{eventId}/exhibitors` | List exhibitors | `getExhibitors` |
| POST | `/zoom_events/events/{eventId}/exhibitors` | Create an exhibitor | `createExhibitor` |
| DELETE | `/zoom_events/events/{eventId}/exhibitors/{exhibitorId}` | Delete an exhibitor | `deleteExhibitor` |
| GET | `/zoom_events/events/{eventId}/exhibitors/{exhibitorId}` | Get an exhibitor | `getExhibitorInfo` |
| PATCH | `/zoom_events/events/{eventId}/exhibitors/{exhibitorId}` | Update exhibitor for an event | `updateExhibitor` |
| GET | `/zoom_events/events/{eventId}/sponsor_tiers` | List sponsor tiers | `ListSponsorTiers` |

### Files

| Method | Endpoint | Summary | Operation ID |
|--------|----------|---------|-------------|
| POST | `/zoom_events/files` | Upload events file | `uploadEventFile` |
| POST | `/zoom_events/files/multipart` | Upload events multipart files | `uploadMultipartEventFile` |
| POST | `/zoom_events/files/multipart/upload` | Initiate and complete the multipart file upload | `initiateAndCompleteAEventMultipartUpload.` |
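
The summaries suggest a three-step flow: initiate through `/files/multipart/upload`, send each part to `/files/multipart`, then complete through `/files/multipart/upload`. A minimal sketch of that ordering only. The three callbacks are placeholders; request bodies, size limits, and the upload host should come from the API Hub operation pages.

```python
import io


def upload_in_parts(stream, initiate, upload_part, complete, part_size):
    """Drive an initiate -> parts -> complete upload via hypothetical callbacks."""
    # Step 1: POST /zoom_events/files/multipart/upload (initiate).
    context = initiate()
    receipts = []
    # Step 2: POST /zoom_events/files/multipart once per chunk.
    while chunk := stream.read(part_size):
        receipts.append(upload_part(context, chunk))
    # Step 3: POST /zoom_events/files/multipart/upload (complete).
    return complete(context, receipts)


# Local stand-ins that record part sizes instead of calling the API.
result = upload_in_parts(
    io.BytesIO(b"0123456789"),
    initiate=lambda: "ctx",
    upload_part=lambda ctx, data: len(data),
    complete=lambda ctx, receipts: receipts,
    part_size=4,
)  # [4, 4, 2]
```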

### Hubs

| Method | Endpoint | Summary | Operation ID |
|--------|----------|---------|-------------|
| GET | `/zoom_events/hubs` | List hubs | `getHubList` |
| GET | `/zoom_events/hubs/{hubId}/hosts` | List hub Hosts | `gethubhostList` |
| POST | `/zoom_events/hubs/{hubId}/hosts` | Creates a new hub host | `createHubHost` |
| DELETE | `/zoom_events/hubs/{hubId}/hosts/{hostUserId}` | Remove hub host | `deleteHubHost` |
| GET | `/zoom_events/hubs/{hubId}/videos` | List hub videos | `ListHubVideos` |

### Registrants

| Method | Endpoint | Summary | Operation ID |
|--------|----------|---------|-------------|
| GET | `/zoom_events/events/{eventId}/registrants` | List registrants | `getRegistrants` |
| GET | `/zoom_events/events/{eventId}/sessions/{sessionId}/attendees` | List session attendees | `getSessionAttendeeList` |

### Reports

| Method | Endpoint | Summary | Operation ID |
|--------|----------|---------|-------------|
| GET | `/zoom_events/events/{eventId}/reports/chat_transcripts` | Get chat transcripts report | `ChatTranscriptsReport` |
| GET | `/zoom_events/events/{eventId}/reports/custom_reports/{customReportId}` | Get custom report | `getCustomEventReport` |
| GET | `/zoom_events/events/{eventId}/reports/event_attendance` | Get event attendance (Live or Lobby) report | `EventAttendanceReport` |
| GET | `/zoom_events/events/{eventId}/reports/sessions/{sessionId}/attendance` | Get session attendance report | `SessionAttendanceReport` |
| GET | `/zoom_events/events/{eventId}/reports/survey` | Get event survey report | `EventSurveyReportApi` |
| GET | `/zoom_events/events/{eventId}/reports/ticket_registration` | Get event registrations report | `EventRegistrationsReport` |
| GET | `/zoom_events/hubs/{hubId}/vod_channels/{channelId}/reports/registrations` | Get VOD channel registration report | `VodChannelReigistration` |

### Sessions

| Method | Endpoint | Summary | Operation ID |
|--------|----------|---------|-------------|
| GET | `/zoom_events/events/{eventId}/sessions` | List sessions | `getEventSessionList` |
| POST | `/zoom_events/events/{eventId}/sessions` | Create a session | `createEventSession` |
| DELETE | `/zoom_events/events/{eventId}/sessions/{sessionId}` | Delete a session | `deleteEventSession` |
| GET | `/zoom_events/events/{eventId}/sessions/{sessionId}` | Get the session information | `getEventSessionInfo` |
| PATCH | `/zoom_events/events/{eventId}/sessions/{sessionId}` | Update a session | `updateEventSession` |
| GET | `/zoom_events/events/{eventId}/sessions/{sessionId}/interpreters` | List session interpreters | `getSessionInterpreterList` |
| PUT | `/zoom_events/events/{eventId}/sessions/{sessionId}/interpreters` | Create or update session interpreters | `updateSessionInterpreters` |
| GET | `/zoom_events/events/{eventId}/sessions/{sessionId}/join_token` | Get ticket session join token by event ID and session ID | `getSessionJoinToken` |
| GET | `/zoom_events/events/{eventId}/sessions/{sessionId}/livestream` | Get session livestream configuration | `getSessionLivestreamConfiguration` |
| PATCH | `/zoom_events/events/{eventId}/sessions/{sessionId}/livestream` | Update session livestream configuration | `UpdateSessionLivestreamConfiguration` |
| GET | `/zoom_events/events/{eventId}/sessions/{sessionId}/polls` | List session polls | `getSessionPolls` |
| PUT | `/zoom_events/events/{eventId}/sessions/{sessionId}/polls` | Create or update session polls | `updateSessionPolls` |
| DELETE | `/zoom_events/events/{eventId}/sessions/{sessionId}/reservations` | Delete session reservations | `DeleteSessionReservations` |
| GET | `/zoom_events/events/{eventId}/sessions/{sessionId}/reservations` | List session reservations | `ListSessionReservations` |
| POST | `/zoom_events/events/{eventId}/sessions/{sessionId}/reservations` | Add session reservations | `AddSessionReservations` |

### Speakers

| Method | Endpoint | Summary | Operation ID |
|--------|----------|---------|-------------|
| GET | `/zoom_events/events/{eventId}/speakers` | List speakers | `getSpeakers` |
| POST | `/zoom_events/events/{eventId}/speakers` | Create a speaker | `createSpeaker` |
| DELETE | `/zoom_events/events/{eventId}/speakers/{speakerId}` | Delete a speaker | `deleteSpeaker` |
| GET | `/zoom_events/events/{eventId}/speakers/{speakerId}` | Get a speaker | `getSpeaker` |
| PATCH | `/zoom_events/events/{eventId}/speakers/{speakerId}` | Update a speaker | `updateSpeaker` |

### Ticket Types

| Method | Endpoint | Summary | Operation ID |
|--------|----------|---------|-------------|
| GET | `/zoom_events/events/{eventId}/questions` | List registration questions for an event | `getRegistrationQuestionsForEvent` |
| PUT | `/zoom_events/events/{eventId}/questions` | Update registration questions for an event | `updateRegistrationQuestionsForEvent` |
| GET | `/zoom_events/events/{eventId}/ticket_types` | List ticket types | `getEventTicketTypes` |
| POST | `/zoom_events/events/{eventId}/ticket_types` | Create an event ticket type | `createTicketType` |
| DELETE | `/zoom_events/events/{eventId}/ticket_types/{ticketTypeId}` | Delete a ticket type | `deleteEventTicketType` |
| PATCH | `/zoom_events/events/{eventId}/ticket_types/{ticketTypeId}` | Update ticket type for an event | `updateTicketType` |
| GET | `/zoom_events/events/{eventId}/ticket_types/{ticketTypeId}/questions` | List registration questions for ticket type | `getRegistrationQuestionsForTicketType` |
| PUT | `/zoom_events/events/{eventId}/ticket_types/{ticketTypeId}/questions` | Update registration questions for ticket type | `updateRegistrationQuestionsForTicketType` |
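
Registration questions exist at two levels, per event and per ticket type, and both accept `GET` and `PUT`. A minimal sketch of selecting the path; the helper name and IDs are hypothetical, and it makes no assumption about how the two sets interact.

```python
from urllib.parse import quote


def questions_path(event_id, ticket_type_id=None):
    """Hypothetical helper: return the event-level or ticket-type-level path."""
    base = f"/zoom_events/events/{quote(event_id, safe='')}"
    if ticket_type_id is None:
        return f"{base}/questions"
    return f"{base}/ticket_types/{quote(ticket_type_id, safe='')}/questions"


event_level = questions_path("evt1")
ticket_level = questions_path("evt1", "tt1")
```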

### Tickets

| Method | Endpoint | Summary | Operation ID |
|--------|----------|---------|-------------|
| GET | `/zoom_events/events/{eventId}/tickets` | List tickets | `getTickets` |
| POST | `/zoom_events/events/{eventId}/tickets` | Create tickets | `createTickets` |
| DELETE | `/zoom_events/events/{eventId}/tickets/{ticketId}` | Delete a ticket | `deleteTicket` |
| GET | `/zoom_events/events/{eventId}/tickets/{ticketId}` | Get a ticket | `getTicketDetails` |
| PATCH | `/zoom_events/events/{eventId}/tickets/{ticketId}` | Update ticket | `Updateticket` |

### Video On-Demand

| Method | Endpoint | Summary | Operation ID |
|--------|----------|---------|-------------|
| GET | `/zoom_events/hubs/{hubId}/vod_channels` | List channels | `getVODChannels` |
| POST | `/zoom_events/hubs/{hubId}/vod_channels` | Create VOD channel | `createVodChannel` |
| DELETE | `/zoom_events/hubs/{hubId}/vod_channels/{channelId}` | Delete VOD channel | `DeleteVODChannel` |
| GET | `/zoom_events/hubs/{hubId}/vod_channels/{channelId}` | Get VOD channel details | `getVODChannelDetail` |
| PATCH | `/zoom_events/hubs/{hubId}/vod_channels/{channelId}` | Update VOD channel | `UpdateVideoChannel` |
| POST | `/zoom_events/hubs/{hubId}/vod_channels/{channelId}/actions` | VOD channel actions | `vodChannelActions` |
| GET | `/zoom_events/hubs/{hubId}/vod_channels/{channelId}/videos` | List VOD channel videos | `ListVODChannelVideos` |
| POST | `/zoom_events/hubs/{hubId}/vod_channels/{channelId}/videos` | Add VOD channel videos | `AddVODChannelVideos` |
| DELETE | `/zoom_events/hubs/{hubId}/vod_channels/{channelId}/videos/{videoId}` | Delete VOD channel video | `DeleteVODChannelVideo` |

### Video On-Demand Registrations

| Method | Endpoint | Summary | Operation ID |
|--------|----------|---------|-------------|
| GET | `/zoom_events/hubs/{hubId}/vod_channels/{channelId}/registration_questions` | Get VOD registration questions | `getRegistrationQuestionsForVODChannel` |
| PUT | `/zoom_events/hubs/{hubId}/vod_channels/{channelId}/registration_questions` | Update VOD channel registration questions | `updateRegistrationQuestionsForVODchannel` |
| GET | `/zoom_events/hubs/{hubId}/vod_channels/{channelId}/registrations` | List VOD registrations | `ListVODRegistration` |
| POST | `/zoom_events/hubs/{hubId}/vod_channels/{channelId}/registrations` | VOD channel registration | `VODTicketRegistration` |

### Videos

| Method | Endpoint | Summary | Operation ID |
|--------|----------|---------|-------------|
| GET | `/zoom_events/videos/{videoId}/metadata` | Get metadata for a specific video | `getVideoMetadata` |
| PATCH | `/zoom_events/videos/{videoId}/metadata` | Update metadata for a specific video | `updateVideoMetadata` |
