# Zoom GraphQL API (Beta)

Flexible data queries with GraphQL as an alternative to REST.

## Overview

The Zoom GraphQL API exposes a single endpoint for querying and mutating Zoom data. Each REST endpoint returns a fixed response shape, whereas a GraphQL query names exactly the fields it needs.

**Status**: Beta (requires signup)

## Key URLs

| Resource | URL |
|----------|-----|
| **Playground** | https://nws.zoom.us/graphql/playground |
| **Beta Signup** | https://beta.zoom.us/key/GRAPHQL |
| **Endpoint** | `https://api.zoom.us/graphql` |

## GraphQL vs REST

| Feature | REST API | GraphQL API |
|---------|----------|-------------|
| Endpoints | 600+ endpoints | Single endpoint |
| Data fetching | Fixed data per endpoint | Client specifies exact fields |
| Multiple resources | Multiple requests | Single request |
| Over-fetching | Common | Avoided by selecting fields |
| Schema | Optional (OpenAPI) | Mandatory, strongly typed |
| Learning curve | Lower | Higher |
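
To make the "single request" and "exact fields" rows concrete, here is a minimal sketch of one request body that asks for a user's email and their meetings together. It assumes `user` exposes `meetings` next to its profile fields, as the query examples on this page suggest; `buildRequestBody` is a hypothetical helper.

```javascript
// Assumption: `user` exposes `meetings` alongside its profile fields.
const USER_WITH_MEETINGS = `
  query UserWithMeetings($userId: ID!) {
    user(id: $userId) {
      email
      meetings(first: 5) {
        edges { node { id topic startTime } }
      }
    }
  }
`;

// Hypothetical helper: serializes a query and its variables into one POST body.
function buildRequestBody(query, variables = {}) {
  return JSON.stringify({ query, variables });
}

const body = buildRequestBody(USER_WITH_MEETINGS, { userId: 'user_abc123' });
console.log(body);
```

With REST, the same data would typically take one call for the user and another for the meeting list.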

## Authentication

GraphQL uses the same OAuth 2.0 access tokens as the REST API, sent as a bearer token:

```javascript
// accessToken is the OAuth 2.0 access token obtained for your app
const headers = {
  'Authorization': `Bearer ${accessToken}`,
  'Content-Type': 'application/json'
};
```

- Server-to-Server OAuth supported
- User-authorized OAuth supported
- Access tokens valid for 1 hour
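
Because tokens expire after an hour, long-running clients usually cache one and renew it shortly before expiry. A minimal sketch, assuming you supply a `requestToken` function that runs your OAuth flow; `createTokenCache` and the five-minute margin are illustrative choices, not part of the Zoom API.

```javascript
// Hypothetical helper: caches a token and renews it before the 1-hour lifetime ends.
function createTokenCache(requestToken, {
  ttlMs = 60 * 60 * 1000,   // 1-hour token lifetime
  marginMs = 5 * 60 * 1000, // assumed safety margin before expiry
  now = Date.now            // injectable clock
} = {}) {
  let token = null;
  let expiresAt = 0;

  return async function getToken() {
    if (token === null || now() >= expiresAt - marginMs) {
      token = await requestToken(); // assumption: resolves to an access token string
      expiresAt = now() + ttlMs;
    }
    return token;
  };
}

// Usage with a stub standing in for a real OAuth call
let issued = 0;
const getToken = createTokenCache(async () => `token-${++issued}`);
getToken().then((token) => console.log(token)); // token-1
```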

## Available Entities

| Entity | Query | Mutation |
|--------|-------|----------|
| Users | ✅ | ✅ |
| Meetings | ✅ | Partial |
| Webinars | ✅ | Partial |
| Chat Channels | Partial | - |
| Cloud Recordings | ✅ | - |
| Dashboards | ✅ | - |
| Groups | Partial | - |
| Reports | Partial | - |

**Note**: While the API is in beta, not every REST endpoint has a GraphQL equivalent. A `-` in the table means no mutations are listed for that entity.

## Query Examples

### List Users

```graphql
query ListUsers {
  users(first: 100) {
    edges {
      node {
        id
        firstName
        lastName
        email
        department
        type
        status
      }
    }
    pageInfo {
      hasNextPage
      endCursor
    }
  }
}
```

### Get User Details

```graphql
query GetUser($userId: ID!) {
  user(id: $userId) {
    id
    firstName
    lastName
    email
    department
    timezone
    type
    createdAt
    lastLoginTime
  }
}
```

Variables:
```json
{
  "userId": "user_abc123"
}
```

### List Meetings

```graphql
query ListMeetings($userId: ID!) {
  user(id: $userId) {
    meetings(first: 50) {
      edges {
        node {
          id
          topic
          type
          startTime
          duration
          timezone
          joinUrl
        }
      }
    }
  }
}
```

### Get Meeting with Participants

```graphql
query GetMeetingDetails($meetingId: ID!) {
  meeting(id: $meetingId) {
    id
    topic
    type
    startTime
    duration
    host {
      id
      firstName
      lastName
      email
    }
    participants {
      edges {
        node {
          id
          name
          email
          joinTime
          leaveTime
        }
      }
    }
  }
}
```
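
List fields such as `participants` come back wrapped in `edges` and `node`, so client code usually unwraps them first. A minimal sketch that flattens the connection and derives attendance time, assuming `joinTime` and `leaveTime` are ISO 8601 strings; both helpers and the sample data are hypothetical.

```javascript
// Hypothetical helper: turns { edges: [{ node }] } into a plain array of nodes.
function nodes(connection) {
  return (connection?.edges ?? []).map((edge) => edge.node);
}

// Hypothetical helper: minutes attended per participant record.
// Assumption: joinTime and leaveTime are ISO 8601 timestamps.
function attendanceMinutes(meeting) {
  return nodes(meeting.participants).map((p) => ({
    name: p.name,
    minutes: Math.round((Date.parse(p.leaveTime) - Date.parse(p.joinTime)) / 60000)
  }));
}

// Made-up sample in the shape of the query result
const meeting = {
  participants: {
    edges: [{
      node: {
        name: 'John Doe',
        joinTime: '2024-01-08T10:00:00Z',
        leaveTime: '2024-01-08T10:45:00Z'
      }
    }]
  }
};

console.log(attendanceMinutes(meeting)); // [ { name: 'John Doe', minutes: 45 } ]
```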

### Get Recordings

```graphql
query GetRecordings($userId: ID!, $from: DateTime!, $to: DateTime!) {
  user(id: $userId) {
    recordings(from: $from, to: $to, first: 50) {
      edges {
        node {
          id
          topic
          startTime
          duration
          totalSize
          recordingFiles {
            id
            fileType
            fileSize
            downloadUrl
          }
        }
      }
    }
  }
}
```
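
This query needs a date range in its variables. A minimal sketch for building one, using the Zoom API's ISO 8601 UTC format (`yyyy-MM-ddTHH:mm:ssZ`); `recordingVariables` is a hypothetical helper.

```javascript
const DAY_MS = 24 * 60 * 60 * 1000;

// Format a date as yyyy-MM-ddTHH:mm:ssZ (UTC, no milliseconds).
const toZoomUtc = (date) => date.toISOString().replace(/\.\d{3}Z$/, 'Z');

// Hypothetical helper: variables covering the `days` days before `end`.
function recordingVariables(userId, days, end = new Date()) {
  const start = new Date(end.getTime() - days * DAY_MS);
  return { userId, from: toZoomUtc(start), to: toZoomUtc(end) };
}

const variables = recordingVariables('user_abc123', 7, new Date('2024-01-08T00:00:00Z'));
console.log(variables.from); // 2024-01-01T00:00:00Z
console.log(variables.to);   // 2024-01-08T00:00:00Z
```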

## Mutation Examples

### Create User

```graphql
mutation CreateUser($input: UserCreateInput!) {
  createUser(input: $input) {
    id
    email
    firstName
    lastName
    type
  }
}
```

Variables:
```json
{
  "input": {
    "action": "CUST_CREATE",
    "userInfo": {
      "email": "newuser@example.com",
      "firstName": "John",
      "lastName": "Doe",
      "type": "BASIC"
    }
  }
}
```

### Update User

```graphql
mutation UpdateUser($userId: ID!, $input: UserUpdateInput!) {
  updateUser(id: $userId, input: $input) {
    id
    firstName
    lastName
    department
  }
}
```

Variables:
```json
{
  "userId": "user_abc123",
  "input": {
    "firstName": "Jonathan",
    "department": "Engineering"
  }
}
```
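
These variables carry only the fields being changed. A minimal sketch that builds them by comparing current and desired values; `buildUpdateVariables` is a hypothetical helper.

```javascript
// Hypothetical helper: keeps only the fields whose value differs.
function buildUpdateVariables(userId, current, desired) {
  const input = Object.fromEntries(
    Object.entries(desired).filter(([key, value]) => current[key] !== value)
  );
  // null signals that there is nothing to send
  return Object.keys(input).length === 0 ? null : { userId, input };
}

const current = { firstName: 'John', lastName: 'Doe', department: 'Sales' };
const desired = { firstName: 'Jonathan', lastName: 'Doe', department: 'Engineering' };

const updateVariables = buildUpdateVariables('user_abc123', current, desired);
console.log(updateVariables.input); // { firstName: 'Jonathan', department: 'Engineering' }
```

The `!==` check compares by value only for scalar fields, so nested objects would need a deeper comparison.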

## Making Requests

### JavaScript/Node.js

```javascript
async function graphqlQuery(query, variables = {}) {
  const response = await fetch('https://api.zoom.us/graphql', {
    method: 'POST',
    headers: {
      'Authorization': `Bearer ${accessToken}`,
      'Content-Type': 'application/json'
    },
    body: JSON.stringify({
      query: query,
      variables: variables
    })
  });
  
  const result = await response.json();
  
  if (result.errors) {
    throw new Error(result.errors[0].message);
  }
  
  return result.data;
}

// Usage
const users = await graphqlQuery(`
  query {
    users(first: 10) {
      edges {
        node {
          id
          email
          firstName
          lastName
        }
      }
    }
  }
`);

console.log(users.users.edges);
```

### Python

```python
import requests

def graphql_query(query, variables=None):
    response = requests.post(
        'https://api.zoom.us/graphql',
        headers={
            'Authorization': f'Bearer {access_token}',
            'Content-Type': 'application/json'
        },
        json={
            'query': query,
            'variables': variables or {}
        }
    )
    
    result = response.json()
    
    if 'errors' in result:
        raise Exception(result['errors'][0]['message'])
    
    return result['data']

# Usage
users = graphql_query('''
    query {
        users(first: 10) {
            edges {
                node {
                    id
                    email
                }
            }
        }
    }
''')
```

### cURL

```bash
curl -X POST https://api.zoom.us/graphql \
  -H "Authorization: Bearer ${ACCESS_TOKEN}" \
  -H "Content-Type: application/json" \
  -d '{
    "query": "query { users(first: 10) { edges { node { id email } } } }"
  }'
```

## Pagination

GraphQL uses cursor-based pagination:

```graphql
query PaginatedUsers($cursor: String) {
  users(first: 100, after: $cursor) {
    edges {
      node {
        id
        email
      }
      cursor
    }
    pageInfo {
      hasNextPage
      endCursor
    }
  }
}
```

Fetching all pages:

```javascript
async function fetchAllUsers() {
  let allUsers = [];
  let cursor = null;
  let hasNextPage = true;
  
  while (hasNextPage) {
    const result = await graphqlQuery(
      `query($cursor: String) {
        users(first: 100, after: $cursor) {
          edges {
            node { id email firstName lastName }
          }
          pageInfo {
            hasNextPage
            endCursor
          }
        }
      }`,
      { cursor }
    );
    
    // Collect this page's users, then advance the cursor
    allUsers.push(...result.users.edges.map(e => e.node));
    hasNextPage = result.users.pageInfo.hasNextPage;
    cursor = result.users.pageInfo.endCursor;
  }
  
  return allUsers;
}
```
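
`fetchAllUsers` holds every result in memory. As an alternative, the same cursor loop can be written as an async generator that yields nodes one page at a time. A minimal sketch, assuming `fetchPage(cursor)` resolves to an object with `edges` and `pageInfo`; `paginate` and the stub pages are hypothetical.

```javascript
// Hypothetical helper: lazily walks a cursor-paginated connection.
// Assumption: fetchPage(cursor) resolves to { edges, pageInfo }.
async function* paginate(fetchPage) {
  let cursor = null; // null requests the first page
  while (true) {
    const { edges, pageInfo } = await fetchPage(cursor);
    for (const edge of edges) {
      yield edge.node;
    }
    if (!pageInfo.hasNextPage) return;
    cursor = pageInfo.endCursor;
  }
}

// Made-up pages keyed by cursor, standing in for real API responses
const pages = new Map([
  [null, { edges: [{ node: { id: 'u1' } }], pageInfo: { hasNextPage: true, endCursor: 'c1' } }],
  ['c1', { edges: [{ node: { id: 'u2' } }], pageInfo: { hasNextPage: false, endCursor: 'c2' } }]
]);

async function main() {
  for await (const user of paginate(async (cursor) => pages.get(cursor))) {
    console.log(user.id); // u1, then u2
  }
}

main();
```

Breaking out of the `for await` loop stops further page requests, which helps when you only need the first match.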

## Error Handling

GraphQL always returns HTTP 200. Errors are in the response body:

```json
{
  "data": null,
  "errors": [
    {
      "message": "User not found",
      "locations": [{ "line": 2, "column": 3 }],
      "path": ["user"],
      "extensions": {
        "code": "NOT_FOUND"
      }
    }
  ]
}
```
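
GraphQL also allows a response to carry both `data` and `errors` when only some fields fail, and each error's `path` identifies the failed field. A minimal sketch for keeping the usable part; `splitResult` and the sample response are hypothetical.

```javascript
// Hypothetical helper: separates usable data from the paths that failed.
function splitResult(result) {
  return {
    data: result.data ?? null,
    // Errors without a path (such as syntax errors) map to an empty string
    failedPaths: (result.errors ?? []).map((e) => (e.path ?? []).join('.'))
  };
}

// Made-up partial response: `user` resolved, `meeting` did not.
const partial = {
  data: { user: { id: 'user_abc123' }, meeting: null },
  errors: [{ message: 'Meeting not found', path: ['meeting'] }]
};

const { data, failedPaths } = splitResult(partial);
console.log(data.user.id); // user_abc123
console.log(failedPaths);  // [ 'meeting' ]
```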

To treat any error as fatal, check for errors before returning `data`:

```javascript
async function safeQuery(query, variables) {
  const response = await fetch('https://api.zoom.us/graphql', {
    method: 'POST',
    headers: {
      'Authorization': `Bearer ${accessToken}`,
      'Content-Type': 'application/json'
    },
    body: JSON.stringify({ query, variables })
  });
  
  const result = await response.json();
  
  if (result.errors && result.errors.length > 0) {
    const error = result.errors[0];
    console.error(`GraphQL Error: ${error.message}`);
    console.error(`Code: ${error.extensions?.code}`);
    throw new Error(error.message);
  }
  
  return result.data;
}
```

## When to Use GraphQL vs REST

### Use GraphQL When:
- Fetching specific fields from complex nested data
- Making multiple related queries in one request
- Building mobile apps where bandwidth matters
- Working with interconnected user, meeting, and webinar data
- Prototyping and exploring the API
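
For multiple related queries in one request, standard GraphQL aliases let the same field appear several times with different arguments. A minimal sketch built on the `user(id:)` field, assuming the endpoint accepts batches of the size you send; `buildUserBatch` and the `u0`, `u1` alias names are hypothetical.

```javascript
// Hypothetical helper: one aliased `user` field and one variable per ID.
// Assumption: the batch stays within any server-side query limits.
function buildUserBatch(userIds) {
  if (userIds.length === 0) {
    throw new Error('At least one user ID is required');
  }
  const params = userIds.map((_, i) => `$id${i}: ID!`).join(', ');
  const fields = userIds.map((_, i) => `u${i}: user(id: $id${i}) { id email }`).join(' ');
  return {
    query: `query UserBatch(${params}) { ${fields} }`,
    // IDs travel as variables rather than being interpolated into the query
    variables: Object.fromEntries(userIds.map((id, i) => [`id${i}`, id]))
  };
}

const batch = buildUserBatch(['user_a', 'user_b']);
console.log(batch.query);
// query UserBatch($id0: ID!, $id1: ID!) { u0: user(id: $id0) { id email } u1: user(id: $id1) { id email } }
```

Results come back keyed by alias, as `data.u0` and `data.u1`.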

### Use REST When:
- You need access to all 600+ endpoints (GraphQL coverage is incomplete)
- You are building a simple CRUD application
- You rely on HTTP caching
- Your team is unfamiliar with GraphQL
- Production stability is critical (GraphQL is in beta)

## Playground

The GraphQL Playground at https://nws.zoom.us/graphql/playground provides:
- Interactive query editor
- Auto-complete and syntax highlighting
- Query history
- Embedded documentation
- Schema explorer

**Note**: Requires beta access.

## Limitations (Beta)

| Limitation | Notes |
|------------|-------|
| Coverage | Not every REST endpoint has a GraphQL equivalent |
| Stability | Features may change during the beta |
| Access | Requires explicit beta signup |
| Documentation | Less comprehensive than REST |

## Resources

- **Playground**: https://nws.zoom.us/graphql/playground
- **Beta Signup**: https://beta.zoom.us/key/GRAPHQL
- **Postman Collection**: https://www.postman.com/zoom-developer/zoom-public-workspace/collection/2ub5ygf/zoom-graphql-collection-beta
- **Blog Post**: https://dev.to/zoom/the-zoom-graphql-api-playground-your-new-favorite-development-tool-59n5
