# Zoom Healthcare API

Authoritative endpoint inventory for Healthcare. This file mirrors the official Zoom API Hub OpenAPI document for this product area.

## Canonical Source

- OpenAPI JSON: https://developers.zoom.us/api-hub/healthcare/methods/endpoints.json
- Base URL: `https://api.zoom.us/v2`
- Authentication details: [authentication.md](authentication.md)

## Notes

- Endpoint methods and paths below are generated from the official Zoom API Hub `paths` object.
- Scopes are defined per operation and often use granular names. Check the API Hub operation page for the exact scopes before implementing a call.
- Use this file for endpoint discovery and inventory. Use `../examples/` for orchestration patterns, not as the canonical source of path names.

## Coverage

| Metric | Value |
|--------|-------|
| Endpoint operations | 3 |
| Path templates | 2 |
| Tags | 1 |

## Tag Index

| Tag | Operations |
|-----|------------|
| clinicalnotes | 3 |
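
The coverage and tag counts above can be reproduced from an OpenAPI `paths` object. This is a minimal sketch, assuming the standard OpenAPI layout in which each path item maps lowercase HTTP methods to operations. The helper name `coverage` is hypothetical, and `PATHS` is a hand-trimmed stand-in built from the endpoints listed in this file.

```python
from collections import Counter

# HTTP method keys allowed on an OpenAPI 3 path item.
HTTP_METHODS = {"get", "put", "post", "delete", "options", "head", "patch", "trace"}


def coverage(paths: dict) -> dict:
    """Count operations, path templates, and operations per tag (hypothetical helper)."""
    operations = 0
    tags = Counter()
    for path_item in paths.values():
        for key, operation in path_item.items():
            # Skip non-operation keys such as `parameters` or `summary`.
            if key in HTTP_METHODS:
                operations += 1
                tags.update(operation.get("tags", []))
    return {"operations": operations, "path_templates": len(paths), "tags": dict(tags)}


# Assumption: trimmed stand-in for the real `paths` object.
PATHS = {
    "/clinical_notes/notes": {
        "get": {"tags": ["clinicalnotes"]},
    },
    "/clinical_notes/notes/{noteId}": {
        "get": {"tags": ["clinicalnotes"]},
        "patch": {"tags": ["clinicalnotes"]},
    },
}

print(coverage(PATHS))
# {'operations': 3, 'path_templates': 2, 'tags': {'clinicalnotes': 3}}
```

There are more operations than path templates because GET and PATCH share `/clinical_notes/notes/{noteId}`.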

## Endpoints by Tag

### clinicalnotes

| Method | Endpoint | Summary | Operation ID |
|--------|----------|---------|-------------|
| GET | `/clinical_notes/notes` | List clinical notes | `GetClinicalNote` |
| GET | `/clinical_notes/notes/{noteId}` | Get a Clinical Note | `GetaClinicalNote` |
| PATCH | `/clinical_notes/notes/{noteId}` | Update a Clinical Note | `UpdateClinicalNote` |
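
The three operations above can be sketched as request builders that join the base URL with each path template. This minimal sketch assumes a bearer access token (see [authentication.md](authentication.md)) and a JSON body for PATCH. The function names and the `ACCESS_TOKEN` and `NOTE_ID` values are hypothetical. Query parameters and PATCH fields are left to the caller because this file does not list them; take them from the API Hub operation page.

```python
import json
from typing import Optional
from urllib.parse import quote, urlencode
from urllib.request import Request

BASE_URL = "https://api.zoom.us/v2"
NOTES_PATH = "/clinical_notes/notes"


def _headers(token: str) -> dict:
    # Assumption: the API accepts a bearer access token.
    return {"Authorization": f"Bearer {token}"}


def _note_url(note_id: str) -> str:
    # Percent-encode the ID so reserved characters such as "/" cannot alter the path.
    return f"{BASE_URL}{NOTES_PATH}/{quote(note_id, safe='')}"


def list_notes(token: str, query: Optional[dict] = None) -> Request:
    """Build the GetClinicalNote request (hypothetical helper)."""
    url = f"{BASE_URL}{NOTES_PATH}"
    if query:
        url = f"{url}?{urlencode(query)}"
    return Request(url, headers=_headers(token), method="GET")


def get_note(token: str, note_id: str) -> Request:
    """Build the GetaClinicalNote request (hypothetical helper)."""
    return Request(_note_url(note_id), headers=_headers(token), method="GET")


def update_note(token: str, note_id: str, fields: dict) -> Request:
    """Build the UpdateClinicalNote request (hypothetical helper)."""
    # Assumption: the PATCH body is JSON; field names come from the caller.
    headers = {**_headers(token), "Content-Type": "application/json"}
    body = json.dumps(fields).encode("utf-8")
    return Request(_note_url(note_id), data=body, headers=headers, method="PATCH")


# Placeholder values; this only builds the request and sends nothing.
request = get_note("ACCESS_TOKEN", "NOTE_ID")
print(request.get_method(), request.full_url)
# GET https://api.zoom.us/v2/clinical_notes/notes/NOTE_ID
```

Pass a built request to `urllib.request.urlopen` to send it. Keeping construction separate from sending makes paths and headers testable without network access.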
