# Zoom Mail API

Authoritative endpoint inventory for the Zoom Mail API. This file mirrors the official Zoom API Hub OpenAPI document for this product area.

## Canonical Source

- OpenAPI JSON: https://developers.zoom.us/api-hub/mail/methods/endpoints.json
- Base URL: `https://api.zoom.us/v2`
- Authentication details: [authentication.md](authentication.md)
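
A full request URL is the base URL plus a path template with its placeholders filled in. The minimal sketch below builds (but does not send) such a request. The `build_request` helper, the token, and the address are hypothetical, and the bearer header and JSON body encoding are assumptions to confirm against [authentication.md](authentication.md) and the operation page.

```python
import json
from urllib.parse import quote
from urllib.request import Request

BASE_URL = "https://api.zoom.us/v2"


def build_request(method, template, token, body=None, **params):
    """Hypothetical helper: fill a path template and attach credentials."""
    # Percent-encode each value so it stays within a single path segment.
    encoded = {name: quote(value, safe="") for name, value in params.items()}
    # Assumption: an OAuth access token is sent as a bearer token.
    headers = {"Authorization": f"Bearer {token}"}
    data = None
    if body is not None:
        # Assumption: request bodies are JSON.
        data = json.dumps(body).encode("utf-8")
        headers["Content-Type"] = "application/json"
    url = BASE_URL + template.format(**encoded)
    return Request(url, data=data, headers=headers, method=method)


# Placeholder token and address.
req = build_request(
    "GET",
    "/emails/mailboxes/{email}/profile",
    "ACCESS_TOKEN",
    email="user@example.com",
)
print(req.get_method(), req.full_url)
# GET https://api.zoom.us/v2/emails/mailboxes/user%40example.com/profile
```

Passing the result to `urllib.request.urlopen` sends it.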

## Notes

- Endpoint methods and paths below are generated from the official Zoom API Hub `paths` object.
- Scopes are defined per operation and often use granular scope names. Check the API Hub operation page for the exact scopes before implementing a call.
- Use this file for endpoint discovery and inventory. Use `../examples/` for orchestration patterns, not as the canonical source of path names.
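
One way to derive endpoint rows from an OpenAPI `paths` object is sketched here. It assumes the standard OpenAPI layout (`summary`, `operationId`, and `tags` on each operation) and is not necessarily the generator used for this file. The `list_operations` helper is hypothetical, and the inline spec is a two-operation stand-in for the real JSON.

```python
# Keys of an OpenAPI path item that denote operations.
HTTP_METHODS = {"get", "put", "post", "delete", "options", "head", "patch", "trace"}


def list_operations(spec):
    """Hypothetical helper: return (tag, method, path, summary, operationId) rows."""
    rows = []
    for path, item in spec["paths"].items():
        for key, operation in item.items():
            # Skip non-operation keys such as "parameters".
            if key not in HTTP_METHODS:
                continue
            for tag in operation.get("tags", ["Untagged"]):
                rows.append((
                    tag,
                    key.upper(),
                    path,
                    operation.get("summary", ""),
                    operation.get("operationId", ""),
                ))
    return sorted(rows)


# Stand-in spec; load the canonical endpoints.json in real use.
spec = {
    "paths": {
        "/emails/mailboxes/{email}/drafts": {
            "parameters": [],
            "get": {"tags": ["Drafts"], "operationId": "list_draft_emails"},
            "post": {"tags": ["Drafts"], "operationId": "create_draft_email"},
        }
    }
}

for tag, method, path, summary, operation_id in list_operations(spec):
    print(tag, method, path, operation_id)
```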

## Coverage

| Metric | Value |
|--------|-------|
| Endpoint operations | 41 |
| Path templates | 26 |
| Tags | 10 |

## Tag Index

| Tag | Operations |
|-----|------------|
| Drafts | 6 |
| History | 1 |
| Labels | 6 |
| Mailbox | 1 |
| Messages | 10 |
| Messages.Attachments | 1 |
| Settings | 2 |
| Settings.Delegates | 4 |
| Settings.Filters | 4 |
| Threads | 6 |
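
The tag counts can be cross-checked against the coverage metrics to catch drift after a regeneration. This sketch assumes each operation carries exactly one tag, since only then do the per-tag counts sum to the operation total. The `is_consistent` helper is hypothetical; the numbers come from the two tables above.

```python
TAG_INDEX = {
    "Drafts": 6,
    "History": 1,
    "Labels": 6,
    "Mailbox": 1,
    "Messages": 10,
    "Messages.Attachments": 1,
    "Settings": 2,
    "Settings.Delegates": 4,
    "Settings.Filters": 4,
    "Threads": 6,
}


def is_consistent(tag_index, operations, tags):
    """Hypothetical check of the tag index against the coverage metrics."""
    # Assumption: one tag per operation, so the counts sum to the total.
    return sum(tag_index.values()) == operations and len(tag_index) == tags


print(is_consistent(TAG_INDEX, operations=41, tags=10))  # True
```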

## Endpoints by Tag

### Drafts

| Method | Endpoint | Summary | Operation ID |
|--------|----------|---------|-------------|
| GET | `/emails/mailboxes/{email}/drafts` | List emails from draft folder | `list_draft_emails` |
| POST | `/emails/mailboxes/{email}/drafts` | Create a new draft email | `create_draft_email` |
| POST | `/emails/mailboxes/{email}/drafts/send` | Send out a draft email | `send_draft_email` |
| DELETE | `/emails/mailboxes/{email}/drafts/{draftId}` | Delete an existing draft email | `delete_draft_email` |
| GET | `/emails/mailboxes/{email}/drafts/{draftId}` | Get the specified draft email | `get_draft_email` |
| PUT | `/emails/mailboxes/{email}/drafts/{draftId}` | Update the specified draft email | `update_draft_email` |

### History

| Method | Endpoint | Summary | Operation ID |
|--------|----------|---------|-------------|
| GET | `/emails/mailboxes/{email}/history` | List history of events for mailbox | `list_mailbox_history` |

### Labels

| Method | Endpoint | Summary | Operation ID |
|--------|----------|---------|-------------|
| GET | `/emails/mailboxes/{email}/labels` | List labels in the mailbox | `list_labels_in_mailbox` |
| POST | `/emails/mailboxes/{email}/labels` | Create a new label in mailbox | `create_label_in_mailbox` |
| DELETE | `/emails/mailboxes/{email}/labels/{labelId}` | Delete an existing label from mailbox | `delete_label_from_mailbox` |
| GET | `/emails/mailboxes/{email}/labels/{labelId}` | Get the specified label in mailbox | `get_label_in_mailbox` |
| PATCH | `/emails/mailboxes/{email}/labels/{labelId}` | Patch the specified label in mailbox | `patch_label_in_mailbox` |
| PUT | `/emails/mailboxes/{email}/labels/{labelId}` | Update the specified label in mailbox | `update_label_in_mailbox` |

### Mailbox

| Method | Endpoint | Summary | Operation ID |
|--------|----------|---------|-------------|
| GET | `/emails/mailboxes/{email}/profile` | Get the mailbox profile | `get_mailbox_profile` |

### Messages

| Method | Endpoint | Summary | Operation ID |
|--------|----------|---------|-------------|
| GET | `/emails/mailboxes/{email}/messages` | List emails from the mailbox | `list_emails` |
| POST | `/emails/mailboxes/{email}/messages` | Create a new email | `create_email` |
| POST | `/emails/mailboxes/{email}/messages/batchDelete` | Batch delete the specified emails | `batch_delete_emails` |
| POST | `/emails/mailboxes/{email}/messages/batchModify` | Batch modify the specified emails | `batch_modify_emails` |
| POST | `/emails/mailboxes/{email}/messages/send` | Send out an email | `send_email` |
| DELETE | `/emails/mailboxes/{email}/messages/{messageId}` | Delete an existing email | `delete_email` |
| GET | `/emails/mailboxes/{email}/messages/{messageId}` | Get the specified email | `get_email` |
| POST | `/emails/mailboxes/{email}/messages/{messageId}/modify` | Update the specified email | `update_email` |
| POST | `/emails/mailboxes/{email}/messages/{messageId}/trash` | Move the specified email to TRASH folder | `trash_email` |
| POST | `/emails/mailboxes/{email}/messages/{messageId}/untrash` | Move the specified email out of TRASH folder | `untrash_email` |
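
Three operations remove messages: `trash_email`, `delete_email`, and `batch_delete_emails`. Only trashing has a listed inverse (`untrash_email`). This sketch plans the calls for a set of messages, using the per-message trash and delete paths. The `plan_removal` helper is hypothetical.

```python
from urllib.parse import quote


def plan_removal(email, message_ids, delete=False):
    """Hypothetical helper: return (method, path, body) calls to remove messages."""
    base = f"/emails/mailboxes/{quote(email, safe='')}/messages"
    if not delete:
        # No batch trash path is listed, so trash each message separately.
        return [
            ("POST", f"{base}/{quote(m, safe='')}/trash", None)
            for m in message_ids
        ]
    return [
        ("DELETE", f"{base}/{quote(m, safe='')}", None)
        for m in message_ids
    ]


# Placeholder address and message IDs.
for planned_call in plan_removal("user@example.com", ["m1", "m2"]):
    print(planned_call)
```

Defaulting to trash keeps the reversible option unless the caller explicitly asks for deletion.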

### Messages.Attachments

| Method | Endpoint | Summary | Operation ID |
|--------|----------|---------|-------------|
| GET | `/emails/mailboxes/{email}/messages/{messageId}/attachments/{attachmentId}` | Get the specified attachment for an email | `get_email_attachment` |
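
An attachment is addressed through its parent message, and no operation for listing attachments appears in this inventory. The hypothetical `attachment_path` helper below only builds the path; the response format is left to the operation page.

```python
from urllib.parse import quote

TEMPLATE = "/emails/mailboxes/{email}/messages/{messageId}/attachments/{attachmentId}"


def attachment_path(email, message_id, attachment_id):
    """Hypothetical helper: build the get_email_attachment path."""
    # Encode all three values, since opaque IDs may contain reserved characters.
    return TEMPLATE.format(
        email=quote(email, safe=""),
        messageId=quote(message_id, safe=""),
        attachmentId=quote(attachment_id, safe=""),
    )


# Placeholder values.
print(attachment_path("user@example.com", "m1", "a/1"))
# /emails/mailboxes/user%40example.com/messages/m1/attachments/a%2F1
```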

### Settings

| Method | Endpoint | Summary | Operation ID |
|--------|----------|---------|-------------|
| GET | `/emails/mailboxes/{email}/settings/vacation` | Get mailbox vacation response setting | `get_mail_vacation_response_setting` |
| PUT | `/emails/mailboxes/{email}/settings/vacation` | Update mailbox vacation response setting | `update_mailbox_vacation_response_setting` |

### Settings.Delegates

| Method | Endpoint | Summary | Operation ID |
|--------|----------|---------|-------------|
| GET | `/emails/mailboxes/{email}/settings/delegates` | List delegates on the mailbox | `list_mailbox_delegates` |
| POST | `/emails/mailboxes/{email}/settings/delegates` | Grant a new delegate access on the mailbox | `grant_mailbox_delegate` |
| DELETE | `/emails/mailboxes/{email}/settings/delegates/{delegateEmail}` | Revoke an existing delegate access from the mailbox | `revoke_mailbox_delegate` |
| GET | `/emails/mailboxes/{email}/settings/delegates/{delegateEmail}` | Get the specified delegate on the mailbox | `get_mailbox_delegate` |
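
Delegate paths can carry two addresses: the mailbox in `{email}` and the delegate in `{delegateEmail}`. Granting posts to the collection path. The helpers below are hypothetical.

```python
from urllib.parse import quote


def delegates_path(email):
    """Hypothetical helper: collection path for a mailbox's delegates."""
    return f"/emails/mailboxes/{quote(email, safe='')}/settings/delegates"


def revoke_delegate(email, delegate):
    """Return (method, path, body) for revoke_mailbox_delegate."""
    return "DELETE", f"{delegates_path(email)}/{quote(delegate, safe='')}", None


# Placeholder addresses; "+" and "@" are both percent-encoded in the path.
print(revoke_delegate("owner@example.com", "ops+mail@example.com")[1])
# /emails/mailboxes/owner%40example.com/settings/delegates/ops%2Bmail%40example.com
```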

### Settings.Filters

| Method | Endpoint | Summary | Operation ID |
|--------|----------|---------|-------------|
| GET | `/emails/mailboxes/{email}/settings/filters` | List email filters | `list_email_filters` |
| POST | `/emails/mailboxes/{email}/settings/filters` | Create an email filter | `create_email_filter` |
| DELETE | `/emails/mailboxes/{email}/settings/filters/{filterId}` | Delete the specified email filter | `delete_email_filter` |
| GET | `/emails/mailboxes/{email}/settings/filters/{filterId}` | Get the specified email filter | `get_email_filter` |
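
No update operation is listed for filters, so changing one likely means creating a replacement and deleting the original. A minimal sketch follows, with a hypothetical `call` function that is assumed to raise an exception on failure. The filter body is passed through unchanged because its schema is not covered here.

```python
from urllib.parse import quote


def replace_filter(call, email, old_filter_id, new_filter):
    """Hypothetical flow; call(method, path, body) is assumed to raise on error."""
    base = f"/emails/mailboxes/{quote(email, safe='')}/settings/filters"
    # Create first: if this raises, the old filter is left in place.
    created = call("POST", base, new_filter)
    call("DELETE", f"{base}/{quote(old_filter_id, safe='')}", None)
    return created


calls = []


def fake_call(method, path, body):
    """Offline stand-in that records the method and path of each call."""
    calls.append((method, path))
    return {}


replace_filter(fake_call, "user@example.com", "filter-1", new_filter={})
print([method for method, _ in calls])  # ['POST', 'DELETE']
```

The trade-off is a short window in which both filters exist.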

### Threads

| Method | Endpoint | Summary | Operation ID |
|--------|----------|---------|-------------|
| GET | `/emails/mailboxes/{email}/threads` | List email threads from the mailbox | `list_email_threads` |
| DELETE | `/emails/mailboxes/{email}/threads/{threadId}` | Delete an existing email thread | `delete_email_thread` |
| GET | `/emails/mailboxes/{email}/threads/{threadId}` | Get the specified email thread | `get_email_thread` |
| POST | `/emails/mailboxes/{email}/threads/{threadId}/modify` | Update the specified thread | `update_email_thread` |
| POST | `/emails/mailboxes/{email}/threads/{threadId}/trash` | Move the specified thread to TRASH folder | `trash_email_thread` |
| POST | `/emails/mailboxes/{email}/threads/{threadId}/untrash` | Move the specified thread out of TRASH folder | `untrash_email_thread` |
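
Threads and messages share the same POST action suffixes (`modify`, `trash`, `untrash`), so one path builder can serve both. The `action_path` helper below is a hypothetical sketch that covers paths only; the `modify` request bodies may differ between the two resources.

```python
from urllib.parse import quote

RESOURCES = {"messages", "threads"}
ACTIONS = {"modify", "trash", "untrash"}


def action_path(email, resource, item_id, action):
    """Hypothetical helper: path for a POST action on a message or thread."""
    # Reject combinations that are not in the endpoint inventory.
    if resource not in RESOURCES or action not in ACTIONS:
        raise ValueError(f"unsupported operation: {resource}/{action}")
    return (
        f"/emails/mailboxes/{quote(email, safe='')}"
        f"/{resource}/{quote(item_id, safe='')}/{action}"
    )


# Placeholder address and thread ID.
print(action_path("user@example.com", "threads", "t1", "trash"))
# /emails/mailboxes/user%40example.com/threads/t1/trash
```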
