# Zoom Marketplace API

Authoritative endpoint inventory for the Zoom Marketplace API. This file mirrors the official Zoom API Hub OpenAPI document for this product area.

## Canonical Source

- OpenAPI JSON: https://developers.zoom.us/api-hub/marketplace/methods/endpoints.json
- Base URL: `https://api.zoom.us/v2`
- Authentication details: [authentication.md](authentication.md)
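
Every path in this file is relative to the base URL. Here is a minimal sketch of composing a request, assuming an OAuth access token sent as a bearer token (confirm against the authentication reference). The `build_request` helper and the token value are hypothetical, and the request is only built, not sent.

```python
import urllib.request

BASE_URL = "https://api.zoom.us/v2"


def build_request(method, path, access_token):
    """Hypothetical helper: build (but do not send) a request for an inventory path."""
    return urllib.request.Request(
        BASE_URL + path,  # plain concatenation keeps the /v2 prefix
        method=method,
        # Assumption: the access token is sent as a bearer token.
        headers={"Authorization": f"Bearer {access_token}"},
    )


req = build_request("GET", "/marketplace/apps", "PLACEHOLDER_TOKEN")
print(req.get_method(), req.full_url)
# GET https://api.zoom.us/v2/marketplace/apps
```

Concatenation is deliberate: `urllib.parse.urljoin` treats a path with a leading `/` as absolute and would drop `/v2` from the base URL.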

## Notes

- Endpoint methods and paths below are generated from the official Zoom API Hub `paths` object.
- Scopes are defined per operation and often use granular scope names. Check the operation's API Hub page for the exact scopes before implementing it.
- Use this file for endpoint discovery and inventory. Use `../examples/` for orchestration patterns, not as the canonical source of path names.
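
Deriving an inventory from a `paths` object can be sketched as follows, which is one way to check this file for drift against the canonical JSON. It assumes a standard OpenAPI layout and groups each operation under its first tag. The `inventory` helper is hypothetical, not the generator used for this file, and `sample_spec` is a trimmed stand-in built from three operations listed here.

```python
from collections import Counter

# A path item can also hold non-operation keys such as "parameters".
HTTP_METHODS = {"get", "put", "post", "delete", "options", "head", "patch", "trace"}


def inventory(spec):
    """Hypothetical helper: flatten `paths` into (tag, method, path, operationId) rows."""
    rows = []
    for path, item in spec.get("paths", {}).items():
        for method, operation in item.items():
            if method not in HTTP_METHODS:
                continue
            # Assumption: an operation is counted under its first tag only.
            tag = (operation.get("tags") or ["Untagged"])[0]
            rows.append((tag, method.upper(), path, operation.get("operationId")))
    return rows


# Trimmed stand-in for the real OpenAPI document.
sample_spec = {
    "paths": {
        "/marketplace/apps/{appId}/manifest": {
            "parameters": [],
            "get": {"tags": ["Manifest"], "operationId": "getAppManifest"},
            "put": {"tags": ["Manifest"], "operationId": "updateAppByManifest"},
        },
        "/zoomapp/deeplink": {
            "post": {"tags": ["Apps"], "operationId": "generateAppDeeplink"},
        },
    }
}

rows = inventory(sample_spec)
operation_count = len(rows)
path_count = len({path for _, _, path, _ in rows})
tag_counts = dict(Counter(tag for tag, _, _, _ in rows))
print(operation_count, path_count, tag_counts)
# 3 2 {'Manifest': 2, 'Apps': 1}
```

The operation count exceeds the path count whenever one path template serves several HTTP methods.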

## Coverage

| Metric | Value |
|--------|-------|
| Endpoint operations | 27 |
| Path templates | 19 |
| Tags | 3 |

## Tag Index

| Tag | Operations |
|-----|------------|
| App | 23 |
| Apps | 1 |
| Manifest | 3 |

## Endpoints by Tag

### App

| Method | Endpoint | Summary | Operation ID |
|--------|----------|---------|-------------|
| POST | `/app/notifications` | Send app notifications | `Sendappnotifications` |
| GET | `/marketplace/app/custom_fields` | Get user's custom field values | `getCustomFieldValues` |
| DELETE | `/marketplace/app/event_subscription` | Unsubscribe app event subscription | `unSubscribeEventSubscription` |
| GET | `/marketplace/app/event_subscription` | Get user or account event subscription | `getUserEventSubscriptions` |
| POST | `/marketplace/app/event_subscription` | Create an event subscription | `createEventSubscription` |
| DELETE | `/marketplace/app/event_subscription/{eventSubscriptionId}` | Delete an event subscription | `deleteEventSubscription` |
| PATCH | `/marketplace/app/event_subscription/{eventSubscriptionId}` | Subscribe an event subscription | `subscribeEventSubscription` |
| GET | `/marketplace/apps` | List apps | `ListApps` |
| POST | `/marketplace/apps` | Create apps | `CreateApps` |
| DELETE | `/marketplace/apps/{appId}` | Deletes an app | `deleteApp` |
| GET | `/marketplace/apps/{appId}` | Get information about an app | `getAppInfo` |
| GET | `/marketplace/apps/{appId}/api_call_logs` | Get API call logs | `Getapicalllogs` |
| POST | `/marketplace/apps/{appId}/deeplink` | Generate Zoom App Deeplink | `GenerateZoomAppDeeplink` |
| POST | `/marketplace/apps/{appId}/preApprove` | Update app pre-approval setting | `Updateapppreapprovalsetting` |
| GET | `/marketplace/apps/{appId}/requests` | Get an app's user requests | `getAppUserRequests` |
| PATCH | `/marketplace/apps/{appId}/requests` | Update app's request status | `updateAppRequestStatus` |
| POST | `/marketplace/apps/{appId}/requests` | Add app allow requests for users | `AddAppAllowRequestsForUsers` |
| POST | `/marketplace/apps/{appId}/rotate_client_secret` | Rotate client secret | `RotateClientSecret` |
| GET | `/marketplace/apps/{appId}/webhook_logs` | Get webhook logs | `getWebhookLogs` |
| GET | `/marketplace/monetization/entitlements` | Get app user entitlements | `getAppUserEntitlementRequests` |
| GET | `/marketplace/users/{userId}/apps` | Get a user's app requests | `getUserAppRequests` |
| PATCH | `/marketplace/users/{userId}/apps/{appId}/subscription` | Enable or disable user app subscription | `Enable/Disableuserappsubscription` |
| GET | `/marketplace/users/{userId}/entitlements` | Get a user's entitlements | `getUserEntitlementRequests` |
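
Several of these operations share a path and differ only by method, and many take `{appId}`, `{userId}`, or `{eventSubscriptionId}` placeholders. The following is a minimal sketch of resolving an operation ID to a method and concrete path. The methods, templates, and operation IDs come from the table, while the `resolve` helper and the ID values are hypothetical.

```python
import re
from urllib.parse import quote

# Subset of the App table: operation ID -> (method, path template).
OPERATIONS = {
    "getAppUserRequests": ("GET", "/marketplace/apps/{appId}/requests"),
    "updateAppRequestStatus": ("PATCH", "/marketplace/apps/{appId}/requests"),
    "unSubscribeEventSubscription": ("DELETE", "/marketplace/app/event_subscription"),
    "deleteEventSubscription": (
        "DELETE",
        "/marketplace/app/event_subscription/{eventSubscriptionId}",
    ),
}


def resolve(operation_id, **params):
    """Hypothetical helper: return (method, path) with placeholders filled in."""
    method, template = OPERATIONS[operation_id]

    def fill(match):
        name = match.group(1)
        if name not in params:
            raise ValueError(f"{operation_id} needs path parameter {name!r}")
        # safe="" also escapes "/", so a value cannot add extra path segments.
        return quote(str(params[name]), safe="")

    return method, re.sub(r"\{(\w+)\}", fill, template)


# "app-123" and "sub-456" are placeholder IDs.
print(resolve("updateAppRequestStatus", appId="app-123"))
# ('PATCH', '/marketplace/apps/app-123/requests')
print(resolve("deleteEventSubscription", eventSubscriptionId="sub-456"))
# ('DELETE', '/marketplace/app/event_subscription/sub-456')
```

Failing on a missing parameter matters here: `DELETE` without the ID segment is `unSubscribeEventSubscription`, a different operation from `deleteEventSubscription`.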

### Apps

| Method | Endpoint | Summary | Operation ID |
|--------|----------|---------|-------------|
| POST | `/zoomapp/deeplink` | Generate an app deeplink | `generateAppDeeplink` |

### Manifest

| Method | Endpoint | Summary | Operation ID |
|--------|----------|---------|-------------|
| POST | `/marketplace/apps/manifest/validate` | Validate an app manifest | `validatingManifest` |
| GET | `/marketplace/apps/{appId}/manifest` | Export an app manifest from an existing app | `getAppManifest` |
| PUT | `/marketplace/apps/{appId}/manifest` | Update an app by manifest | `updateAppByManifest` |
