# Zoom Meetings API

Authoritative endpoint inventory for Meetings. This file mirrors the official Zoom API Hub OpenAPI document for this product area.

## Canonical Source

- OpenAPI JSON: https://developers.zoom.us/api-hub/meetings/methods/endpoints.json
- Base URL: `https://api.zoom.us/v2`
- Authentication details: [authentication.md](authentication.md)
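
Endpoint paths in this file are relative to the base URL. The following minimal sketch joins the base URL with a path template, assuming an OAuth access token sent as a `Bearer` header (see the authentication reference for how to obtain one). `build_request`, `ACCESS_TOKEN`, and the meeting ID are hypothetical. The request is built but not sent.

```python
from urllib.parse import quote
from urllib.request import Request

BASE_URL = "https://api.zoom.us/v2"


def build_request(method, template, token, **params):
    """Hypothetical helper: fill a path template and attach the token."""
    # Percent-encode each value so it stays inside a single path segment.
    encoded = {name: quote(str(value), safe="") for name, value in params.items()}
    url = BASE_URL + template.format(**encoded)
    # Assumption: the access token is passed as a Bearer header.
    return Request(url, method=method, headers={"Authorization": f"Bearer {token}"})


req = build_request("GET", "/meetings/{meetingId}", "ACCESS_TOKEN", meetingId=123456789)
print(req.get_method(), req.full_url)  # GET https://api.zoom.us/v2/meetings/123456789
```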

## Notes

- Endpoint methods and paths below are generated from the official Zoom API Hub `paths` object.
- Scopes are defined per operation and are often granular. Check the operation's API Hub page for the exact scopes before implementing it.
- Use this file for endpoint discovery and inventory. Use `../examples/` for orchestration patterns, not as the canonical source of path names.
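
As a rough illustration of how such rows can be derived from a `paths` object, the sketch below flattens a standard OpenAPI layout (path, then lowercase HTTP method, then operation). It is not the generator used for this file; `list_operations` and the inline `sample_spec` are hypothetical, with values copied from the Tracking Field table.

```python
# Keys of an OpenAPI path item that describe operations.
HTTP_METHODS = {"get", "put", "post", "delete", "options", "head", "patch", "trace"}


def list_operations(spec):
    """Hypothetical helper: return (method, path, summary, operationId) rows."""
    rows = []
    for path, item in sorted(spec["paths"].items()):
        for method, op in sorted(item.items()):
            # Skip non-operation keys such as shared "parameters".
            if method in HTTP_METHODS:
                rows.append((method.upper(), path, op.get("summary", ""), op.get("operationId", "")))
    return rows


# Hypothetical excerpt standing in for the downloaded endpoints.json.
sample_spec = {
    "paths": {
        "/tracking_fields": {
            "post": {"summary": "Create a tracking field", "operationId": "trackingfieldCreate"},
            "get": {"summary": "List tracking fields", "operationId": "trackingfieldList"},
            "parameters": [],
        }
    }
}

for method, path, summary, op_id in list_operations(sample_spec):
    print(f"| {method} | `{path}` | {summary} | `{op_id}` |")
```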

## Coverage

| Metric | Value |
|--------|-------|
| Endpoint operations | 183 |
| Path templates | 128 |
| Tags | 19 |

## Tag Index

| Tag | Operations |
|-----|------------|
| Archiving | 6 |
| Cloud Recording | 17 |
| Devices | 13 |
| H323 Devices | 4 |
| In-Meeting Apps | 2 |
| In-Meeting Features | 5 |
| Invitation & Registration | 10 |
| Live streaming | 4 |
| Meetings | 13 |
| PAC | 1 |
| Polls | 7 |
| Reports | 23 |
| SIP Phone | 4 |
| Summaries | 3 |
| Surveys | 3 |
| Templates | 2 |
| Tracking Field | 5 |
| TSP | 8 |
| Webinars | 53 |
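
The per-tag counts sum to the 183 operations in the Coverage table. To check whether these numbers still match the live document, a sketch like the one below could recompute them, assuming each operation carries a standard OpenAPI `tags` array. `coverage` and `sample_spec` are hypothetical.

```python
from collections import Counter

HTTP_METHODS = {"get", "put", "post", "delete", "options", "head", "patch", "trace"}


def coverage(spec):
    """Hypothetical helper: count operations, path templates, and operations per tag."""
    operations = 0
    tags = Counter()
    for item in spec["paths"].values():
        for method, op in item.items():
            if method in HTTP_METHODS:
                operations += 1
                # Assumption: tags follow the standard OpenAPI "tags" array.
                tags.update(op.get("tags", []))
    return {"operations": operations, "paths": len(spec["paths"]), "tags": dict(tags)}


# Hypothetical excerpt standing in for the downloaded endpoints.json.
sample_spec = {
    "paths": {
        "/tsp": {"get": {"tags": ["TSP"]}, "patch": {"tags": ["TSP"]}},
        "/users/{userId}/pac": {"get": {"tags": ["PAC"]}},
    }
}

print(coverage(sample_spec))
```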

## Endpoints by Tag

### Archiving

| Method | Endpoint | Summary | Operation ID |
|--------|----------|---------|-------------|
| GET | `/archive_files` | List archived files | `listArchivedFiles` |
| GET | `/archive_files/statistics` | Get archived file statistics | `getArchivedFileStatistics` |
| PATCH | `/archive_files/{fileId}` | Update an archived file's auto-delete status | `updateArchivedFile` |
| GET | `/meetings/{meetingId}/jointoken/local_archiving` | Get a meeting's archive token for local archiving | `meetingLocalArchivingArchiveToken` |
| DELETE | `/past_meetings/{meetingUUID}/archive_files` | Delete a meeting's archived files | `deleteArchivedFiles` |
| GET | `/past_meetings/{meetingUUID}/archive_files` | Get a meeting's archived files | `getArchivedFiles` |
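
The `{meetingUUID}` paths take a UUID string rather than the numeric meeting ID, so the value needs URL encoding. This sketch assumes the rule that a UUID starting with `/` or containing `//` must be encoded twice; confirm it on the operation's API Hub page. `encode_uuid` and the sample UUIDs are hypothetical.

```python
from urllib.parse import quote


def encode_uuid(uuid):
    """Hypothetical helper: encode a meeting UUID for use as a path segment."""
    once = quote(uuid, safe="")
    # Assumption: a leading "/" or an embedded "//" requires double encoding.
    if uuid.startswith("/") or "//" in uuid:
        return quote(once, safe="")
    return once


print(f"/past_meetings/{encode_uuid('abc==')}/archive_files")
# /past_meetings/abc%3D%3D/archive_files
print(f"/past_meetings/{encode_uuid('/abc==')}/archive_files")
# /past_meetings/%252Fabc%253D%253D/archive_files
```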

### Cloud Recording

| Method | Endpoint | Summary | Operation ID |
|--------|----------|---------|-------------|
| DELETE | `/meetings/{meetingId}/recordings` | Delete meeting or webinar recordings | `recordingDelete` |
| GET | `/meetings/{meetingId}/recordings` | Get meeting recordings | `recordingGet` |
| GET | `/meetings/{meetingId}/recordings/analytics_details` | Get a meeting or webinar recording's analytics details | `analytics_details` |
| GET | `/meetings/{meetingId}/recordings/analytics_summary` | Get a meeting or webinar recording's analytics summary | `analytics_summary` |
| GET | `/meetings/{meetingId}/recordings/registrants` | List recording registrants | `meetingRecordingRegistrants` |
| POST | `/meetings/{meetingId}/recordings/registrants` | Create a recording registrant | `meetingRecordingRegistrantCreate` |
| GET | `/meetings/{meetingId}/recordings/registrants/questions` | Get registration questions | `recordingRegistrantsQuestionsGet` |
| PATCH | `/meetings/{meetingId}/recordings/registrants/questions` | Update registration questions | `recordingRegistrantQuestionUpdate` |
| PUT | `/meetings/{meetingId}/recordings/registrants/status` | Update a registrant's status | `meetingRecordingRegistrantStatus` |
| GET | `/meetings/{meetingId}/recordings/settings` | Get meeting recording settings | `recordingSettingUpdate` |
| PATCH | `/meetings/{meetingId}/recordings/settings` | Update meeting recording settings | `recordingSettingsUpdate` |
| DELETE | `/meetings/{meetingId}/recordings/{recordingId}` | Delete a recording file for a meeting or webinar | `recordingDeleteOne` |
| PUT | `/meetings/{meetingId}/recordings/{recordingId}/status` | Recover a single recording | `recordingStatusUpdateOne` |
| DELETE | `/meetings/{meetingId}/transcript` | Delete a meeting or webinar transcript | `DeleteMeetingTranscript` |
| GET | `/meetings/{meetingId}/transcript` | Get a meeting transcript | `GetMeetingTranscript` |
| PUT | `/meetings/{meetingUUID}/recordings/status` | Recover meeting recordings | `recordingStatusUpdate` |
| GET | `/users/{userId}/recordings` | List all recordings | `recordingsList` |
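
Deleting and recovering a single file pair up as `recordingDeleteOne` and `recordingStatusUpdateOne`. A minimal sketch of both requests follows, assuming an `action=trash` query parameter for a recoverable delete and an `{"action": "recover"}` body; verify both on API Hub. The function names, token, and IDs are hypothetical, and nothing is sent.

```python
import json
from urllib.request import Request

BASE_URL = "https://api.zoom.us/v2"


def trash_recording(token, meeting_id, recording_id):
    """Hypothetical helper for recordingDeleteOne."""
    # Assumption: action=trash moves the file to trash instead of deleting it permanently.
    url = f"{BASE_URL}/meetings/{meeting_id}/recordings/{recording_id}?action=trash"
    return Request(url, method="DELETE", headers={"Authorization": f"Bearer {token}"})


def recover_recording(token, meeting_id, recording_id):
    """Hypothetical helper for recordingStatusUpdateOne."""
    url = f"{BASE_URL}/meetings/{meeting_id}/recordings/{recording_id}/status"
    body = json.dumps({"action": "recover"}).encode()  # Assumed body shape.
    headers = {"Authorization": f"Bearer {token}", "Content-Type": "application/json"}
    return Request(url, data=body, method="PUT", headers=headers)


trash = trash_recording("ACCESS_TOKEN", "123456789", "rec-1")
recover = recover_recording("ACCESS_TOKEN", "123456789", "rec-1")
print(trash.get_method(), trash.full_url)
print(recover.get_method(), recover.full_url)
```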

### Devices

| Method | Endpoint | Summary | Operation ID |
|--------|----------|---------|-------------|
| GET | `/devices` | List devices | `listDevices` |
| POST | `/devices` | Add a new device | `addDevice` |
| GET | `/devices/groups` | Get ZDM group info | `Getzdmgroupinfo` |
| POST | `/devices/zpa/assignment` | Assign a device to a user or common area | `Assigndevicetoauser/commonarea` |
| GET | `/devices/zpa/settings` | Get Zoom Phone Appliance settings by user ID | `GetZpaDeviceListProfileSettingOfaUser` |
| POST | `/devices/zpa/upgrade` | Upgrade ZPA firmware or app | `UpgradeZpas/app` |
| DELETE | `/devices/zpa/vendors/{vendor}/mac_addresses/{macAddress}` | Delete a ZPA device by vendor and MAC address | `DeleteZpaDeviceByVendorAndMacAddress` |
| GET | `/devices/zpa/zdm_groups/{zdmGroupId}/versions` | Get ZPA version info | `GetZpaVersioninfo` |
| DELETE | `/devices/{deviceId}` | Delete device | `deleteDevice` |
| GET | `/devices/{deviceId}` | Get device detail | `getDevice` |
| PATCH | `/devices/{deviceId}` | Change device | `updateDevice` |
| PATCH | `/devices/{deviceId}/assign_group` | Assign a device to a group | `assginGroup` |
| PATCH | `/devices/{deviceId}/assignment` | Change device association | `changeDeviceAssociation` |

### H323 Devices

| Method | Endpoint | Summary | Operation ID |
|--------|----------|---------|-------------|
| GET | `/h323/devices` | List H.323/SIP devices | `deviceList` |
| POST | `/h323/devices` | Create an H.323/SIP device | `deviceCreate` |
| DELETE | `/h323/devices/{deviceId}` | Delete an H.323/SIP device | `deviceDelete` |
| PATCH | `/h323/devices/{deviceId}` | Update an H.323/SIP device | `deviceUpdate` |

### In-Meeting Apps

| Method | Endpoint | Summary | Operation ID |
|--------|----------|---------|-------------|
| DELETE | `/meetings/{meetingId}/open_apps` | Delete a meeting app | `meetingAppDelete` |
| POST | `/meetings/{meetingId}/open_apps` | Add a meeting app | `meetingAppAdd` |

### In-Meeting Features

| Method | Endpoint | Summary | Operation ID |
|--------|----------|---------|-------------|
| DELETE | `/live_meetings/{meetingId}/chat/messages/{messageId}` | Delete a live meeting message | `deleteMeetingChatMessageById` |
| PATCH | `/live_meetings/{meetingId}/chat/messages/{messageId}` | Update a live meeting message | `updateMeetingChatMessageById` |
| PATCH | `/live_meetings/{meetingId}/events` | In-meeting controls | `inMeetingControl` |
| GET | `/meetings/{meetingId}/jointoken/local_recording` | Get a meeting's join token for local recording | `meetingLocalRecordingJoinToken` |
| GET | `/meetings/{meetingId}/token` | Get a meeting's token | `meetingToken` |

### Invitation & Registration

| Method | Endpoint | Summary | Operation ID |
|--------|----------|---------|-------------|
| POST | `/meetings/{meetingId}/batch_registrants` | Perform batch registration | `addBatchRegistrants` |
| GET | `/meetings/{meetingId}/invitation` | Get meeting invitation | `meetingInvitation` |
| POST | `/meetings/{meetingId}/invite_links` | Create a meeting's invite links | `meetingInviteLinksCreate` |
| GET | `/meetings/{meetingId}/registrants` | List meeting registrants | `meetingRegistrants` |
| POST | `/meetings/{meetingId}/registrants` | Add a meeting registrant | `meetingRegistrantCreate` |
| GET | `/meetings/{meetingId}/registrants/questions` | List registration questions | `meetingRegistrantsQuestionsGet` |
| PATCH | `/meetings/{meetingId}/registrants/questions` | Update registration questions | `meetingRegistrantQuestionUpdate` |
| PUT | `/meetings/{meetingId}/registrants/status` | Update a registrant's status | `meetingRegistrantStatus` |
| DELETE | `/meetings/{meetingId}/registrants/{registrantId}` | Delete a meeting registrant | `meetingregistrantdelete` |
| GET | `/meetings/{meetingId}/registrants/{registrantId}` | Get a meeting registrant | `meetingRegistrantGet` |
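
For a meeting that requires manual approval, `meetingRegistrantCreate` would typically be followed by `meetingRegistrantStatus`. The sketch below builds both requests with the body fields `email`, `first_name`, `action`, and `registrants`; `json_request`, the token, and the sample values are hypothetical.

```python
import json
from urllib.request import Request

BASE_URL = "https://api.zoom.us/v2"


def json_request(method, path, token, body):
    """Hypothetical helper: build (but do not send) a JSON request."""
    headers = {"Authorization": f"Bearer {token}", "Content-Type": "application/json"}
    return Request(BASE_URL + path, data=json.dumps(body).encode(), method=method, headers=headers)


meeting_id = 123456789  # Hypothetical meeting ID.

# meetingRegistrantCreate
add = json_request(
    "POST",
    f"/meetings/{meeting_id}/registrants",
    "ACCESS_TOKEN",
    {"email": "ada@example.com", "first_name": "Ada"},
)

# meetingRegistrantStatus; registrants are listed by ID.
approve = json_request(
    "PUT",
    f"/meetings/{meeting_id}/registrants/status",
    "ACCESS_TOKEN",
    {"action": "approve", "registrants": [{"id": "REGISTRANT_ID"}]},
)

print(add.get_method(), add.full_url)
print(approve.get_method(), approve.full_url)
```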

### Live streaming

| Method | Endpoint | Summary | Operation ID |
|--------|----------|---------|-------------|
| GET | `/meetings/{meetingId}/jointoken/live_streaming` | Get a meeting's join token for live streaming | `meetingLiveStreamingJoinToken` |
| GET | `/meetings/{meetingId}/livestream` | Get livestream details | `getMeetingLiveStreamDetails` |
| PATCH | `/meetings/{meetingId}/livestream` | Update a livestream | `meetingLiveStreamUpdate` |
| PATCH | `/meetings/{meetingId}/livestream/status` | Update livestream status | `meetingLiveStreamStatusUpdate` |
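
Stream configuration and stream state are separate endpoints: `meetingLiveStreamUpdate` sets the destination and `meetingLiveStreamStatusUpdate` changes its status. A minimal sketch, assuming the body fields `stream_url`, `stream_key`, `page_url`, and `action`; `livestream_requests` and the sample URLs are hypothetical.

```python
import json
from urllib.request import Request

BASE_URL = "https://api.zoom.us/v2"


def livestream_requests(token, meeting_id, stream_url, stream_key, page_url):
    """Hypothetical helper: return the configure and start requests, in order."""
    headers = {"Authorization": f"Bearer {token}", "Content-Type": "application/json"}
    base = f"{BASE_URL}/meetings/{meeting_id}/livestream"
    # Assumed field names for the destination settings.
    config = {"stream_url": stream_url, "stream_key": stream_key, "page_url": page_url}
    # Assumed action value that begins streaming.
    start = {"action": "start"}
    return [
        Request(base, data=json.dumps(config).encode(), method="PATCH", headers=headers),
        Request(f"{base}/status", data=json.dumps(start).encode(), method="PATCH", headers=headers),
    ]


steps = livestream_requests(
    "ACCESS_TOKEN", 123456789, "rtmp://example.com/live", "STREAM_KEY", "https://example.com/watch"
)
for step in steps:
    print(step.get_method(), step.full_url)
```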

### Meetings

| Method | Endpoint | Summary | Operation ID |
|--------|----------|---------|-------------|
| PATCH | `/live_meetings/{meetingId}/rtms_app/status` | Update participant Real-Time Media Streams (RTMS) app status | `meetingRTMSStatusUpdate` |
| DELETE | `/meetings/{meetingId}` | Delete a meeting | `meetingDelete` |
| GET | `/meetings/{meetingId}` | Get a meeting | `meeting` |
| PATCH | `/meetings/{meetingId}` | Update a meeting | `meetingUpdate` |
| POST | `/meetings/{meetingId}/sip_dialing` | Get a meeting SIP URI with passcode | `getSipDialingWithPasscode` |
| PUT | `/meetings/{meetingId}/status` | Update meeting status | `meetingStatus` |
| GET | `/past_meetings/{meetingId}` | Get past meeting details | `pastMeetingDetails` |
| GET | `/past_meetings/{meetingId}/instances` | List past meeting instances | `pastMeetings` |
| GET | `/past_meetings/{meetingId}/participants` | Get past meeting participants | `pastMeetingParticipants` |
| GET | `/past_meetings/{meetingId}/qa` | List past meetings' Q&A | `listPastMeetingQA` |
| GET | `/users/{userId}/meetings` | List meetings | `meetings` |
| POST | `/users/{userId}/meetings` | Create a meeting | `meetingCreate` |
| GET | `/users/{userId}/upcoming_meetings` | List upcoming meetings | `listUpcomingMeeting` |
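
Meetings are created under a user (`/users/{userId}/meetings`) and then addressed by ID (`/meetings/{meetingId}`). The sketch below builds a `meetingCreate` request, assuming `me` is accepted as `userId` and that `topic`, `type` (2 for a scheduled meeting), `start_time`, and `duration` (minutes) are valid fields. `create_meeting_request`, `send`, and the sample values are hypothetical.

```python
import json
from urllib.request import Request, urlopen

BASE_URL = "https://api.zoom.us/v2"


def create_meeting_request(token, topic, start_time, duration, user_id="me"):
    """Hypothetical helper for meetingCreate."""
    # Assumed fields; type 2 is assumed to mean a scheduled meeting.
    body = {"topic": topic, "type": 2, "start_time": start_time, "duration": duration}
    headers = {"Authorization": f"Bearer {token}", "Content-Type": "application/json"}
    url = f"{BASE_URL}/users/{user_id}/meetings"
    return Request(url, data=json.dumps(body).encode(), method="POST", headers=headers)


def send(request):
    """Hypothetical helper: send a request and decode its JSON response."""
    with urlopen(request) as response:
        return json.load(response)


req = create_meeting_request("ACCESS_TOKEN", "Weekly sync", "2030-01-15T17:00:00Z", 30)
print(req.get_method(), req.full_url)  # POST https://api.zoom.us/v2/users/me/meetings
```

With a valid token, `send(req)` would perform the call; keeping construction separate from sending makes the request easy to inspect first.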

### PAC

| Method | Endpoint | Summary | Operation ID |
|--------|----------|---------|-------------|
| GET | `/users/{userId}/pac` | List a user's PAC accounts | `userPACs` |

### Polls

| Method | Endpoint | Summary | Operation ID |
|--------|----------|---------|-------------|
| POST | `/meetings/{meetingId}/batch_polls` | Perform batch poll creation | `createBatchPolls` |
| GET | `/meetings/{meetingId}/polls` | List meeting polls | `meetingPolls` |
| POST | `/meetings/{meetingId}/polls` | Create a meeting poll | `meetingPollCreate` |
| DELETE | `/meetings/{meetingId}/polls/{pollId}` | Delete a meeting poll | `meetingPollDelete` |
| GET | `/meetings/{meetingId}/polls/{pollId}` | Get a meeting poll | `meetingPollGet` |
| PUT | `/meetings/{meetingId}/polls/{pollId}` | Update a meeting poll | `meetingPollUpdate` |
| GET | `/past_meetings/{meetingId}/polls` | List a past meeting's poll results | `listPastMeetingPolls` |
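
A minimal sketch of a `meetingPollCreate` request with one single-choice question, assuming a body of `title` plus a `questions` list with `name`, `type`, and `answers`; check the operation's schema on API Hub. `create_poll_request` and the sample values are hypothetical.

```python
import json
from urllib.request import Request

BASE_URL = "https://api.zoom.us/v2"


def create_poll_request(token, meeting_id, title, question, answers):
    """Hypothetical helper for meetingPollCreate."""
    # Assumed schema; "single" is assumed to mean one answer per participant.
    body = {
        "title": title,
        "questions": [{"name": question, "type": "single", "answers": list(answers)}],
    }
    headers = {"Authorization": f"Bearer {token}", "Content-Type": "application/json"}
    url = f"{BASE_URL}/meetings/{meeting_id}/polls"
    return Request(url, data=json.dumps(body).encode(), method="POST", headers=headers)


req = create_poll_request("ACCESS_TOKEN", 123456789, "Check-in", "Ready to ship?", ["Yes", "No"])
print(req.get_method(), req.full_url)
```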

### Reports

| Method | Endpoint | Summary | Operation ID |
|--------|----------|---------|-------------|
| GET | `/report/activities` | Get sign-in / sign-out activity report | `reportSignInSignOutActivities` |
| GET | `/report/billing` | Get billing reports | `getBillingReport` |
| GET | `/report/billing/invoices` | Get billing invoice reports | `getBillingInvoicesReports` |
| GET | `/report/cloud_recording` | Get cloud recording usage report | `reportCloudRecording` |
| GET | `/report/daily` | Get daily usage report | `reportDaily` |
| GET | `/report/history_meetings` | Get history meeting and webinar list | `Gethistorymeetingandwebinarlist` |
| GET | `/report/meeting_activities` | Get a meeting activities report | `reportMeetingactivitylogs` |
| GET | `/report/meetings/{meetingId}` | Get meeting detail reports | `reportMeetingDetails` |
| GET | `/report/meetings/{meetingId}/participants` | Get meeting participant reports | `reportMeetingParticipants` |
| GET | `/report/meetings/{meetingId}/polls` | Get meeting poll reports | `reportMeetingPolls` |
| GET | `/report/meetings/{meetingId}/qa` | Get meeting Q&A report | `reportMeetingQA` |
| GET | `/report/meetings/{meetingId}/survey` | Get meeting survey report | `reportMeetingSurvey` |
| GET | `/report/operationlogs` | Get operation logs report | `reportOperationLogs` |
| GET | `/report/remote_support` | Get remote support report | `Getremotesupportreport` |
| GET | `/report/telephone` | Get telephone reports | `reportTelephone` |
| GET | `/report/upcoming_events` | Get upcoming events report | `reportUpcomingEvents` |
| GET | `/report/users` | Get active or inactive host reports | `reportUsers` |
| GET | `/report/users/{userId}/meetings` | Get meeting reports | `reportMeetings` |
| GET | `/report/webinars/{webinarId}` | Get webinar detail reports | `reportWebinarDetails` |
| GET | `/report/webinars/{webinarId}/participants` | Get webinar participant reports | `reportWebinarParticipants` |
| GET | `/report/webinars/{webinarId}/polls` | Get webinar poll reports | `reportWebinarPolls` |
| GET | `/report/webinars/{webinarId}/qa` | Get webinar Q&A report | `reportWebinarQA` |
| GET | `/report/webinars/{webinarId}/survey` | Get webinar survey report | `reportWebinarSurvey` |
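
List-style reports such as `reportMeetingParticipants` can span several pages. This sketch walks them, assuming `page_size` and `next_page_token` query parameters and a `participants` array in each response. `iter_participants` and `fetch_json` are hypothetical; canned pages stand in for HTTP responses.

```python
from urllib.parse import urlencode

BASE_URL = "https://api.zoom.us/v2"


def iter_participants(meeting_id, fetch_json, page_size=100):
    """Hypothetical helper: yield participants across all report pages."""
    token = ""
    while True:
        query = {"page_size": page_size}
        if token:
            query["next_page_token"] = token  # Assumed pagination parameter.
        url = f"{BASE_URL}/report/meetings/{meeting_id}/participants?{urlencode(query)}"
        page = fetch_json(url)
        yield from page.get("participants", [])
        token = page.get("next_page_token", "")
        # Assumption: an empty or missing token marks the last page.
        if not token:
            return


# Canned responses in place of authenticated HTTP calls.
pages = iter([
    {"participants": [{"name": "Ada"}], "next_page_token": "t1"},
    {"participants": [{"name": "Lin"}], "next_page_token": ""},
])
names = [p["name"] for p in iter_participants(123456789, lambda url: next(pages))]
print(names)  # ['Ada', 'Lin']
```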

### SIP Phone

| Method | Endpoint | Summary | Operation ID |
|--------|----------|---------|-------------|
| GET | `/sip_phones/phones` | List SIP phones | `ListSIPPhonePhones` |
| POST | `/sip_phones/phones` | Enable a SIP phone | `EnableSIPPhonePhones` |
| DELETE | `/sip_phones/phones/{phoneId}` | Delete a SIP phone | `deleteSIPPhonePhones` |
| PATCH | `/sip_phones/phones/{phoneId}` | Update a SIP phone | `UpdateSIPPhonePhones` |

### Summaries

| Method | Endpoint | Summary | Operation ID |
|--------|----------|---------|-------------|
| GET | `/meetings/meeting_summaries` | List an account's meeting or webinar summaries | `Listmeetingsummaries` |
| DELETE | `/meetings/{meetingId}/meeting_summary` | Delete a meeting or webinar summary | `Deletemeetingorwebinarsummary` |
| GET | `/meetings/{meetingId}/meeting_summary` | Get a meeting or webinar summary | `Getameetingsummary` |

### Surveys

| Method | Endpoint | Summary | Operation ID |
|--------|----------|---------|-------------|
| DELETE | `/meetings/{meetingId}/survey` | Delete a meeting survey | `meetingSurveyDelete` |
| GET | `/meetings/{meetingId}/survey` | Get a meeting survey | `meetingSurveyGet` |
| PATCH | `/meetings/{meetingId}/survey` | Update a meeting survey | `meetingSurveyUpdate` |

### Templates

| Method | Endpoint | Summary | Operation ID |
|--------|----------|---------|-------------|
| GET | `/users/{userId}/meeting_templates` | List meeting templates | `listMeetingTemplates` |
| POST | `/users/{userId}/meeting_templates` | Create a meeting template from an existing meeting | `meetingTemplateCreate` |

### Tracking Field

| Method | Endpoint | Summary | Operation ID |
|--------|----------|---------|-------------|
| GET | `/tracking_fields` | List tracking fields | `trackingfieldList` |
| POST | `/tracking_fields` | Create a tracking field | `trackingfieldCreate` |
| DELETE | `/tracking_fields/{fieldId}` | Delete a tracking field | `trackingfieldDelete` |
| GET | `/tracking_fields/{fieldId}` | Get a tracking field | `trackingfieldGet` |
| PATCH | `/tracking_fields/{fieldId}` | Update a tracking field | `trackingfieldUpdate` |

### TSP

| Method | Endpoint | Summary | Operation ID |
|--------|----------|---------|-------------|
| GET | `/tsp` | Get an account's TSP information | `tsp` |
| PATCH | `/tsp` | Update an account's TSP information | `tspUpdate` |
| GET | `/users/{userId}/tsp` | List a user's TSP accounts | `userTSPs` |
| POST | `/users/{userId}/tsp` | Add a user's TSP account | `userTSPCreate` |
| PATCH | `/users/{userId}/tsp/settings` | Set global dial-in URL for a TSP user | `tspUrlUpdate` |
| DELETE | `/users/{userId}/tsp/{tspId}` | Delete a user's TSP account | `userTSPDelete` |
| GET | `/users/{userId}/tsp/{tspId}` | Get a user's TSP account | `userTSP` |
| PATCH | `/users/{userId}/tsp/{tspId}` | Update a TSP account | `userTSPUpdate` |

### Webinars

| Method | Endpoint | Summary | Operation ID |
|--------|----------|---------|-------------|
| DELETE | `/live_webinars/{webinarId}/chat/messages/{messageId}` | Delete a live webinar message | `deleteWebinarChatMessageById` |
| GET | `/past_webinars/{webinarId}/absentees` | Get webinar absentees | `webinarAbsentees` |
| GET | `/past_webinars/{webinarId}/instances` | List past webinar instances | `pastWebinars` |
| GET | `/past_webinars/{webinarId}/participants` | List webinar participants | `listWebinarParticipants` |
| GET | `/past_webinars/{webinarId}/polls` | List past webinar poll results | `listPastWebinarPollResults` |
| GET | `/past_webinars/{webinarId}/qa` | List Q&As of a past webinar | `listPastWebinarQA` |
| GET | `/users/{userId}/webinar_templates` | List webinar templates | `listWebinarTemplates` |
| POST | `/users/{userId}/webinar_templates` | Create a webinar template | `webinarTemplateCreate` |
| GET | `/users/{userId}/webinars` | List webinars | `webinars` |
| POST | `/users/{userId}/webinars` | Create a webinar | `webinarCreate` |
| DELETE | `/webinars/{webinarId}` | Delete a webinar | `webinarDelete` |
| GET | `/webinars/{webinarId}` | Get a webinar | `webinar` |
| PATCH | `/webinars/{webinarId}` | Update a webinar | `webinarUpdate` |
| POST | `/webinars/{webinarId}/batch_registrants` | Perform batch registration | `addBatchWebinarRegistrants` |
| GET | `/webinars/{webinarId}/branding` | Get a webinar's session branding | `getWebinarBranding` |
| DELETE | `/webinars/{webinarId}/branding/name_tags` | Delete a webinar's branding name tag | `deleteWebinarBrandingNameTag` |
| POST | `/webinars/{webinarId}/branding/name_tags` | Create a webinar's branding name tag | `createWebinarBrandingNameTag` |
| PATCH | `/webinars/{webinarId}/branding/name_tags/{nameTagId}` | Update a webinar's branding name tag | `updateWebinarBrandingNameTag` |
| DELETE | `/webinars/{webinarId}/branding/virtual_backgrounds` | Delete a webinar's branding virtual backgrounds | `deleteWebinarBrandingVB` |
| PATCH | `/webinars/{webinarId}/branding/virtual_backgrounds` | Set a webinar's default branding virtual background | `setWebinarBrandingVB` |
| POST | `/webinars/{webinarId}/branding/virtual_backgrounds` | Upload a webinar's branding virtual background | `uploadWebinarBrandingVB` |
| DELETE | `/webinars/{webinarId}/branding/wallpaper` | Delete a webinar's branding wallpaper | `deleteWebinarBrandingWallpaper` |
| POST | `/webinars/{webinarId}/branding/wallpaper` | Upload a webinar's branding wallpaper | `uploadWebinarBrandingWallpaper` |
| POST | `/webinars/{webinarId}/invite_links` | Create a webinar's invite links | `webinarInviteLinksCreate` |
| GET | `/webinars/{webinarId}/jointoken/live_streaming` | Get a webinar's join token for live streaming | `webinarLiveStreamingJoinToken` |
| GET | `/webinars/{webinarId}/jointoken/local_archiving` | Get a webinar's archive token for local archiving | `webinarLocalArchivingArchiveToken` |
| GET | `/webinars/{webinarId}/jointoken/local_recording` | Get a webinar's join token for local recording | `webinarLocalRecordingJoinToken` |
| GET | `/webinars/{webinarId}/livestream` | Get livestream details | `getWebinarLiveStreamDetails` |
| PATCH | `/webinars/{webinarId}/livestream` | Update a livestream | `webinarLiveStreamUpdate` |
| PATCH | `/webinars/{webinarId}/livestream/status` | Update livestream status | `webinarLiveStreamStatusUpdate` |
| DELETE | `/webinars/{webinarId}/panelists` | Remove all panelists | `webinarPanelistsDelete` |
| GET | `/webinars/{webinarId}/panelists` | List panelists | `webinarPanelists` |
| POST | `/webinars/{webinarId}/panelists` | Add panelists | `webinarPanelistCreate` |
| DELETE | `/webinars/{webinarId}/panelists/{panelistId}` | Remove a panelist | `webinarPanelistDelete` |
| GET | `/webinars/{webinarId}/polls` | List a webinar's polls | `webinarPolls` |
| POST | `/webinars/{webinarId}/polls` | Create a webinar's poll | `webinarPollCreate` |
| DELETE | `/webinars/{webinarId}/polls/{pollId}` | Delete a webinar poll | `webinarPollDelete` |
| GET | `/webinars/{webinarId}/polls/{pollId}` | Get a webinar poll | `webinarPollGet` |
| PUT | `/webinars/{webinarId}/polls/{pollId}` | Update a webinar poll | `webinarPollUpdate` |
| GET | `/webinars/{webinarId}/registrants` | List webinar registrants | `webinarRegistrants` |
| POST | `/webinars/{webinarId}/registrants` | Add a webinar registrant | `webinarRegistrantCreate` |
| GET | `/webinars/{webinarId}/registrants/questions` | List registration questions | `webinarRegistrantsQuestionsGet` |
| PATCH | `/webinars/{webinarId}/registrants/questions` | Update registration questions | `webinarRegistrantQuestionUpdate` |
| PUT | `/webinars/{webinarId}/registrants/status` | Update a registrant's status | `webinarRegistrantStatus` |
| DELETE | `/webinars/{webinarId}/registrants/{registrantId}` | Delete a webinar registrant | `deleteWebinarRegistrant` |
| GET | `/webinars/{webinarId}/registrants/{registrantId}` | Get a webinar registrant | `webinarRegistrantGet` |
| POST | `/webinars/{webinarId}/sip_dialing` | Get a webinar SIP URI with passcode | `getWebinarSipDialingWithPasscode` |
| PUT | `/webinars/{webinarId}/status` | Update webinar status | `webinarStatus` |
| DELETE | `/webinars/{webinarId}/survey` | Delete a webinar survey | `webinarSurveyDelete` |
| GET | `/webinars/{webinarId}/survey` | Get a webinar survey | `webinarSurveyGet` |
| PATCH | `/webinars/{webinarId}/survey` | Update a webinar survey | `webinarSurveyUpdate` |
| GET | `/webinars/{webinarId}/token` | Get a webinar's token | `webinarToken` |
| GET | `/webinars/{webinarId}/tracking_sources` | Get webinar tracking sources | `getTrackingSources` |
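
The panelist endpoints have no counterpart in the meeting tags. A minimal sketch of a `webinarPanelistCreate` request, assuming a `panelists` list of objects with `name` and `email`; verify the schema on API Hub. `add_panelists_request`, the token, and the sample values are hypothetical.

```python
import json
from urllib.request import Request

BASE_URL = "https://api.zoom.us/v2"


def add_panelists_request(token, webinar_id, people):
    """Hypothetical helper for webinarPanelistCreate; people is (name, email) pairs."""
    # Assumed body shape: several panelists submitted in one call.
    body = {"panelists": [{"name": name, "email": email} for name, email in people]}
    headers = {"Authorization": f"Bearer {token}", "Content-Type": "application/json"}
    url = f"{BASE_URL}/webinars/{webinar_id}/panelists"
    return Request(url, data=json.dumps(body).encode(), method="POST", headers=headers)


req = add_panelists_request(
    "ACCESS_TOKEN", 987654321, [("Ada", "ada@example.com"), ("Lin", "lin@example.com")]
)
print(req.get_method(), req.full_url)
```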
