# Zoom Number Management API

Authoritative endpoint inventory for Number Management. This file mirrors the official Zoom API Hub OpenAPI document for this product area.

## Canonical Source

- OpenAPI JSON: https://developers.zoom.us/api-hub/number-management/methods/endpoints.json
- Base URL: `https://api.zoom.us/v2`
- Authentication details: [authentication.md](authentication.md)
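
A minimal sketch of how the base URL combines with an endpoint path, assuming OAuth bearer-token authentication (confirm in [authentication.md](authentication.md)). `build_request` and `ACCESS_TOKEN` are hypothetical names; the request is built but not sent.

```python
import urllib.request

BASE_URL = "https://api.zoom.us/v2"


def build_request(method: str, path: str, token: str) -> urllib.request.Request:
    """Hypothetical helper: join the base URL and an inventory path."""
    # Assumption: the access token is sent as an OAuth bearer token.
    headers = {"Authorization": f"Bearer {token}"}
    return urllib.request.Request(BASE_URL + path, headers=headers, method=method)


# "ACCESS_TOKEN" is a placeholder, not a real credential.
req = build_request("GET", "/number_management/numbers", "ACCESS_TOKEN")
print(req.get_method(), req.full_url)
# GET https://api.zoom.us/v2/number_management/numbers
```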

## Notes

- Endpoint methods and paths below are generated from the official Zoom API Hub `paths` object.
- Scopes are defined per operation and often use granular names. Check the operation's API Hub page for the exact scopes before implementing a call.
- Use this file for endpoint discovery and inventory. Use `../examples/` for orchestration patterns, not as the canonical source of path names.
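
To check this inventory against the current spec, you can flatten the `paths` object into table rows. This is a sketch, not the generator used for this file; it assumes the JSON follows the standard OpenAPI layout. `inventory_rows` is hypothetical, and `sample` is a hand-trimmed stand-in for the downloaded document.

```python
HTTP_METHODS = {"get", "put", "post", "delete", "options", "head", "patch", "trace"}


def inventory_rows(spec: dict) -> list:
    """Hypothetical helper: return (method, path, summary, operationId) rows."""
    rows = []
    for path, item in spec["paths"].items():
        for key, op in item.items():
            # Path items can also hold non-operation keys such as "parameters".
            if key in HTTP_METHODS:
                rows.append((key.upper(), path, op.get("summary", ""), op.get("operationId", "")))
    # Sort by path, then by method.
    return sorted(rows, key=lambda row: (row[1], row[0]))


# Assumption: standard OpenAPI shape; trimmed stand-in for endpoints.json.
sample = {
    "paths": {
        "/number_management/numbers/{phoneNumberId}": {
            "parameters": [],
            "patch": {"summary": "Update a phone number", "operationId": "updatePhoneNumberDetail"},
            "get": {"summary": "Get a phone number", "operationId": "getPhoneNumber"},
        }
    }
}

rows = inventory_rows(sample)
for method, path, summary, op_id in rows:
    print(f"| {method} | `{path}` | {summary} | `{op_id}` |")
```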

## Coverage

| Metric | Value |
|--------|-------|
| Endpoint operations | 28 |
| Path templates | 17 |
| Tags | 6 |

## Tag Index

| Tag | Operations |
|-----|------------|
| Cloud Peering Provider Exchange | 5 |
| Phone Numbers | 6 |
| Phone Plan | 1 |
| Setting | 4 |
| SMS Campaigns | 4 |
| SMS Consent | 8 |
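
The per-tag counts add up to the operation total (5 + 6 + 1 + 4 + 4 + 8 = 28). A sketch for recomputing the coverage metrics, assuming each operation carries a standard OpenAPI `tags` array; `coverage` is hypothetical and `sample` covers only three of the operations.

```python
from collections import Counter

HTTP_METHODS = {"get", "put", "post", "delete", "options", "head", "patch", "trace"}


def coverage(spec: dict) -> dict:
    """Hypothetical helper: count operations, path templates, and operations per tag."""
    ops = [
        op
        for item in spec["paths"].values()
        for key, op in item.items()
        if key in HTTP_METHODS
    ]
    # Assumption: operations list their tags; a multi-tag operation counts once per tag.
    per_tag = Counter(tag for op in ops for tag in op.get("tags", []))
    return {"operations": len(ops), "paths": len(spec["paths"]), "tags": dict(per_tag)}


# Trimmed stand-in for the downloaded spec.
sample = {
    "paths": {
        "/number_management/plan": {"get": {"tags": ["Phone Plan"]}},
        "/number_management/numbers": {
            "delete": {"tags": ["Phone Numbers"]},
            "get": {"tags": ["Phone Numbers"]},
        },
    }
}

stats = coverage(sample)
print(stats)
```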

## Endpoints by Tag

### Cloud Peering Provider Exchange

| Method | Endpoint | Summary | Operation ID |
|--------|----------|---------|-------------|
| GET | `/number_management/carrier/peering_numbers` | List peering phone numbers for provider | `Listpeeringphonenumbersforprovider` |
| DELETE | `/number_management/peering_numbers` | Remove peering phone numbers | `deletePeeringPhoneNumbers` |
| GET | `/number_management/peering_numbers` | List peering phone numbers | `listPeeringPhoneNumbers` |
| PATCH | `/number_management/peering_numbers` | Update peering phone numbers | `updatePeeringPhoneNumbers` |
| POST | `/number_management/peering_numbers` | Add peering phone numbers | `addPeeringPhoneNumbers` |
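
Four of these operations share `/number_management/peering_numbers`, so the HTTP method selects the action. A minimal sketch of that mapping, assuming bearer authentication and JSON request bodies; `peering_request` is hypothetical, and body fields are left to the caller because this inventory does not list them.

```python
import json
import urllib.request

URL = "https://api.zoom.us/v2/number_management/peering_numbers"

# Operation IDs and methods come from the table.
METHODS = {
    "listPeeringPhoneNumbers": "GET",
    "addPeeringPhoneNumbers": "POST",
    "updatePeeringPhoneNumbers": "PATCH",
    "deletePeeringPhoneNumbers": "DELETE",
}


def peering_request(operation_id: str, token: str, body=None) -> urllib.request.Request:
    """Hypothetical helper: build (but do not send) a peering-number request."""
    headers = {"Authorization": f"Bearer {token}"}  # assumption: bearer auth
    data = None
    if body is not None:
        # Assumption: JSON body; take the field names from the API Hub page.
        data = json.dumps(body).encode("utf-8")
        headers["Content-Type"] = "application/json"
    return urllib.request.Request(URL, data=data, headers=headers, method=METHODS[operation_id])


list_req = peering_request("listPeeringPhoneNumbers", "ACCESS_TOKEN")
add_req = peering_request("addPeeringPhoneNumbers", "ACCESS_TOKEN", body={})
print(list_req.get_method(), add_req.get_method())  # GET POST
```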

### Phone Numbers

| Method | Endpoint | Summary | Operation ID |
|--------|----------|---------|-------------|
| PATCH | `/number_management/allocation` | Allocate/Unallocate phone numbers | `AllocateNumber` |
| POST | `/number_management/byoc_numbers` | Add BYOC phone numbers | `AddBYOCPhoneNumber` |
| DELETE | `/number_management/numbers` | Delete phone numbers | `DeleteNumbers` |
| GET | `/number_management/numbers` | List phone numbers | `listPhoneNumbers` |
| GET | `/number_management/numbers/{phoneNumberId}` | Get a phone number | `getPhoneNumber` |
| PATCH | `/number_management/numbers/{phoneNumberId}` | Update a phone number | `updatePhoneNumberDetail` |
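
A sketch of walking all results from `listPhoneNumbers`. It assumes the operation uses token pagination with `page_size` and `next_page_token`, which this inventory does not confirm; verify both on the operation page. `iter_pages` and `fake_fetch` are hypothetical.

```python
from urllib.parse import urlencode

URL = "https://api.zoom.us/v2/number_management/numbers"


def iter_pages(fetch_json, page_size: int = 30):
    """Hypothetical helper: yield each decoded page until no token is returned."""
    token = None
    while True:
        # Assumption: page_size / next_page_token query parameters.
        params = {"page_size": page_size}
        if token:
            params["next_page_token"] = token
        page = fetch_json(f"{URL}?{urlencode(params)}")
        yield page
        token = page.get("next_page_token")
        if not token:
            return


# Offline stand-in for an authenticated GET that returns decoded JSON.
requested = []
canned = iter([{"next_page_token": "abc"}, {"next_page_token": ""}])


def fake_fetch(url: str) -> dict:
    requested.append(url)
    return next(canned)


pages = list(iter_pages(fake_fetch))
print(len(pages))  # 2
```

Yielding whole pages avoids assuming the name of the array field in the response.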

### Phone Plan

| Method | Endpoint | Summary | Operation ID |
|--------|----------|---------|-------------|
| GET | `/number_management/plan` | List phone number plan information | `Listphonenumberplaninformation` |
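
A minimal sketch of calling this endpoint and surfacing HTTP errors, assuming bearer authentication and a JSON response. `get_plan` and `fake_opener` are hypothetical, and the stubbed body is not the real response schema.

```python
import io
import json
import urllib.error
import urllib.request

URL = "https://api.zoom.us/v2/number_management/plan"


def get_plan(token: str, opener=urllib.request.urlopen) -> dict:
    """Hypothetical helper: GET the plan endpoint and decode the JSON body."""
    # Assumption: bearer authentication and a JSON response body.
    req = urllib.request.Request(URL, headers={"Authorization": f"Bearer {token}"})
    try:
        with opener(req, timeout=10) as resp:
            return json.load(resp)
    except urllib.error.HTTPError as err:
        raise RuntimeError(f"GET {URL} failed with HTTP {err.code}") from err


def fake_opener(req, timeout):
    # Offline stub; the payload is illustrative only.
    return io.BytesIO(b'{"example": true}')


plan = get_plan("ACCESS_TOKEN", opener=fake_opener)
print(plan)  # {'example': True}
```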

### Setting

| Method | Endpoint | Summary | Operation ID |
|--------|----------|---------|-------------|
| GET | `/number_management/ported_numbers/orders` | List ported numbers | `Listportednumbers` |
| GET | `/number_management/ported_numbers/orders/{orderId}` | Get ported numbers details | `Getportednumbersdetails` |
| GET | `/number_management/sip_groups` | List SIP groups | `ListSIPgroups` |
| GET | `/number_management/sip_trunks` | List BYOC SIP trunks | `ListBYOCSIPtrunks` |
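
Templates such as `{orderId}` must be filled in before a call. One way to do it, percent-encoding the value so that reserved characters cannot change the path; `expand` and the sample ID are hypothetical, and the real ID format is not specified here.

```python
import re
from urllib.parse import quote

BASE_URL = "https://api.zoom.us/v2"


def expand(template: str, **params: str) -> str:
    """Hypothetical helper: substitute {name} placeholders in a path template."""
    # safe="" also encodes "/", keeping the value inside a single path segment.
    # A missing parameter raises KeyError instead of producing a malformed URL.
    path = re.sub(r"\{(\w+)\}", lambda m: quote(params[m.group(1)], safe=""), template)
    return BASE_URL + path


# "A/B 1" is a made-up ID chosen to show the encoding.
url = expand("/number_management/ported_numbers/orders/{orderId}", orderId="A/B 1")
print(url)
# https://api.zoom.us/v2/number_management/ported_numbers/orders/A%2FB%201
```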

### SMS Campaigns

| Method | Endpoint | Summary | Operation ID |
|--------|----------|---------|-------------|
| GET | `/number_management/sms_campaigns` | List SMS campaigns | `listAccountSMSCampaigns` |
| GET | `/number_management/sms_campaigns/{smsCampaignId}` | Get an SMS campaign | `GetSMSCampaign` |
| DELETE | `/number_management/sms_campaigns/{smsCampaignId}/phone_numbers` | Unassign phone number from SMS campaign | `unassignCampaignPhoneNumber` |
| POST | `/number_management/sms_campaigns/{smsCampaignId}/phone_numbers` | Assign a phone number to SMS campaign | `assignCampaignPhoneNumbers` |
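
Assignment and unassignment use the same `phone_numbers` sub-resource with different methods. A sketch of one call order for moving a number between campaigns. `move_plan` and the campaign IDs are hypothetical; how each call identifies the number (query or body) must come from the operation page.

```python
from urllib.parse import quote

CAMPAIGNS = "/number_management/sms_campaigns"


def move_plan(source_id: str, target_id: str) -> list:
    """Hypothetical helper: return ordered (method, path) pairs without sending them."""
    source = f"{CAMPAIGNS}/{quote(source_id, safe='')}"
    target = f"{CAMPAIGNS}/{quote(target_id, safe='')}"
    # This helper's order: unassign, then assign, then read the target campaign back.
    return [
        ("DELETE", f"{source}/phone_numbers"),  # unassignCampaignPhoneNumber
        ("POST", f"{target}/phone_numbers"),    # assignCampaignPhoneNumbers
        ("GET", target),                        # GetSMSCampaign
    ]


steps = move_plan("old-campaign", "new-campaign")
for method, path in steps:
    print(method, path)
```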

### SMS Consent

| Method | Endpoint | Summary | Operation ID |
|--------|----------|---------|-------------|
| DELETE | `/number_management/sms_consent` | Delete SMS consent policies | `DeleteSMSConsents` |
| GET | `/number_management/sms_consent` | List SMS consent policies | `ListSMSConsents` |
| POST | `/number_management/sms_consent` | Create an SMS consent policy | `CreateSMSConsent` |
| GET | `/number_management/sms_consent/{consentId}` | Get an SMS consent policy | `GetSMSConsent` |
| PATCH | `/number_management/sms_consent/{consentId}` | Update an SMS consent policy | `UpdateSMSConsent` |
| DELETE | `/number_management/sms_consent/{consentId}/phone_numbers` | Unassign phone numbers from SMS consent policy | `UnassignPhoneNumbersFromConsent` |
| GET | `/number_management/sms_consent/{consentId}/phone_numbers` | List phone numbers assigned to SMS consent policy | `ListConsentPhoneNumbers` |
| POST | `/number_management/sms_consent/{consentId}/phone_numbers` | Assign phone numbers to SMS consent policy | `AssignPhoneNumbersToConsent` |
