# OpenAPI / Swagger Specifications

Zoom publishes OpenAPI (Swagger 2.0) specifications for API client generation and tooling integration. These files are deprecated and describe only part of the API.

## Official Specifications

### Zoom API v2 (Current)

| Property | Value |
|----------|-------|
| Format | Swagger 2.0 (JSON) |
| Status | **Deprecated** spec, last updated November 2018 (the v2 API itself is current) |
| Coverage | ~103 endpoints (subset of full API) |
| Download | [openapi.v2.json](https://raw.githubusercontent.com/zoom/api/442998230a148f403c3d1de1fe7aa54937354fa9/openapi.v2.json) |
| Repository | [github.com/zoom/api](https://github.com/zoom/api) |

### Zoom API v1 (Legacy)

| Property | Value |
|----------|-------|
| Format | Swagger 2.0 (JSON) |
| Status | **Deprecated** |
| Coverage | ~93 endpoints |
| Download | [openapi.v2.json](https://raw.githubusercontent.com/zoom/api-v1/5478bfe304a827f97acfed9aa5a0ba840b8d1aa9/openapi.v2.json) |
| Repository | [github.com/zoom/api-v1](https://github.com/zoom/api-v1) |

## Coverage Limitations

The official OpenAPI specs cover only a **small subset** of Zoom's 600+ endpoints:

| Covered | NOT Covered |
|---------|-------------|
| Meetings | Phone API |
| Users | Team Chat API |
| Accounts | Mail API |
| Groups | Calendar API |
| Reports | Rooms API |
| Webinars | Clips API |
| H.323 Devices | Whiteboard API |
| IM Groups | Contact Center API |
| | AI Companion API |
| | 20+ other modern APIs |
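Before relying on a spec, it helps to check whether it describes the endpoints you need. The following is a minimal sketch that lists the operations in a parsed Swagger 2.0 document and tests for a path prefix. The helper names (`listOperations`, `coversPrefix`) and the `sample` spec are hypothetical and exist only for illustration.

```typescript
// Only the part of a Swagger 2.0 document that this check reads.
interface SwaggerSpec {
  paths: Record<string, Record<string, unknown>>;
}

const HTTP_METHODS = ['get', 'put', 'post', 'delete', 'options', 'head', 'patch'];

// Hypothetical helper: returns one "METHOD /path" string per operation.
function listOperations(spec: SwaggerSpec): string[] {
  const operations: string[] = [];
  for (const [path, item] of Object.entries(spec.paths)) {
    for (const key of Object.keys(item)) {
      // Path items can also hold non-operation keys such as `parameters`.
      if (HTTP_METHODS.includes(key)) {
        operations.push(`${key.toUpperCase()} ${path}`);
      }
    }
  }
  return operations;
}

// Hypothetical helper: true if any path equals the prefix or sits beneath it.
function coversPrefix(spec: SwaggerSpec, prefix: string): boolean {
  return Object.keys(spec.paths).some(
    (path) => path === prefix || path.startsWith(`${prefix}/`),
  );
}

// Illustrative stand-in for the real spec file.
const sample: SwaggerSpec = {
  paths: {
    '/users': { get: {}, post: {} },
    '/users/{userId}/meetings': { parameters: [], get: {} },
  },
};

console.log(listOperations(sample).length); // 3
console.log(coversPrefix(sample, '/phone')); // false
```

To run this against the real file, replace `sample` with the parsed contents of `openapi.v2.json`.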

## Recommended Alternative: Zoom Rivet

Instead of the outdated OpenAPI specs, Zoom recommends **Zoom Rivet**, its official API client library.

### Installation

```bash
npm install @zoom/rivet
```

### Usage

```typescript
import Zoom from '@zoom/rivet';

const zoom = new Zoom({
  accountId: process.env.ZOOM_ACCOUNT_ID,
  clientId: process.env.ZOOM_CLIENT_ID,
  clientSecret: process.env.ZOOM_CLIENT_SECRET,
});

// Create a meeting
const meeting = await zoom.meetings.create({
  userId: 'me',
  body: {
    topic: 'My Meeting',
    type: 2,
    duration: 60,
  },
});

// List users
const users = await zoom.users.list();

// Get recordings
const recordings = await zoom.cloudRecordings.list({
  userId: 'me',
  from: '2024-01-01',
  to: '2024-01-31',
});
```

### Why Rivet Over OpenAPI?

| Aspect | OpenAPI Specs | Zoom Rivet |
|--------|---------------|------------|
| Coverage | ~103 endpoints | Full API |
| Maintenance | Deprecated (2018) | Actively maintained |
| Type Safety | Requires codegen | Built-in TypeScript |
| Auth Handling | Manual | Automatic token management |
| Pagination | Manual | Built-in helpers |
| Rate Limiting | Manual | Built-in retry logic |
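To make the "Manual" entries concrete, here is a rough sketch of the pagination and rate-limit handling that a client generated from the specs leaves to you. It assumes the list endpoint pages with `page_size` and `next_page_token` and signals rate limiting with HTTP 429. The helper names, page size, retry count, and backoff delays are illustrative choices, not Zoom or Rivet defaults.

```typescript
// Minimal fetch shape, injectable so the logic can run without the network.
type FetchFn = (
  url: string,
  init: { headers: Record<string, string> },
) => Promise<{ ok: boolean; status: number; json(): Promise<any> }>;

const MAX_RETRIES = 3; // Assumption: illustrative retry budget

// Hypothetical helper: exponential backoff (base, 2x base, 4x base, ...).
function backoffMs(attempt: number, baseMs: number): number {
  return baseMs * 2 ** attempt;
}

// Hypothetical helper: GET a JSON body, retrying only on HTTP 429.
async function getJson(url: string, token: string, fetchFn: FetchFn, baseMs: number) {
  for (let attempt = 0; ; attempt++) {
    const res = await fetchFn(url, { headers: { Authorization: `Bearer ${token}` } });
    if (res.ok) return res.json();
    if (res.status !== 429 || attempt >= MAX_RETRIES) {
      throw new Error(`Request failed with status ${res.status}`);
    }
    await new Promise((resolve) => setTimeout(resolve, backoffMs(attempt, baseMs)));
  }
}

// Hypothetical helper: follow next_page_token until it comes back empty.
async function listAllUsers(
  token: string,
  fetchFn: FetchFn = fetch,
  baseMs = 500,
): Promise<unknown[]> {
  const users: unknown[] = [];
  let pageToken = '';
  do {
    const query = new URLSearchParams({ page_size: '100' });
    if (pageToken) query.set('next_page_token', pageToken);
    const url = `https://api.zoom.us/v2/users?${query.toString()}`;
    const page = await getJson(url, token, fetchFn, baseMs);
    users.push(...page.users);
    pageToken = page.next_page_token ?? '';
  } while (pageToken);
  return users;
}
```

Retrying only on 429 keeps other failures, such as an expired token, visible instead of hiding them behind repeated attempts.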

## Using OpenAPI Specs Anyway

If you still need the OpenAPI specs (e.g., for custom tooling), download the spec and generate a client from it:

### Download the Spec

```bash
# Download Zoom API v2 spec
curl -o zoom-api-v2.json \
  https://raw.githubusercontent.com/zoom/api/442998230a148f403c3d1de1fe7aa54937354fa9/openapi.v2.json
```
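Without the `-f` flag, `curl -o` saves the response body even when the request fails, so a quick sanity check on the file can save a confusing generator error later. This minimal sketch checks only that the text parses as JSON and has the three top-level fields Swagger 2.0 requires; it is not a full validator, and `checkSpec` is a hypothetical name.

```typescript
// Hypothetical helper: returns a list of problems (empty means the basics pass).
function checkSpec(text: string): string[] {
  let doc: unknown;
  try {
    doc = JSON.parse(text);
  } catch (err) {
    // An HTTP error page or truncated download ends up here.
    return [`Invalid JSON: ${(err as Error).message}`];
  }
  if (typeof doc !== 'object' || doc === null || Array.isArray(doc)) {
    return ['Top-level value is not an object'];
  }

  const spec = doc as Record<string, unknown>;
  const problems: string[] = [];
  if (spec.swagger !== '2.0') {
    problems.push('Expected "swagger": "2.0"');
  }
  // Swagger 2.0 requires `info` and `paths` alongside `swagger`.
  for (const field of ['info', 'paths']) {
    if (!(field in spec)) problems.push(`Missing required field: ${field}`);
  }
  return problems;
}

console.log(checkSpec('{"swagger":"2.0","info":{},"paths":{}}').length); // 0
```

Pass it the contents of `zoom-api-v2.json`, and use Swagger Editor for a complete validation pass.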

### Generate TypeScript Client

```bash
# Using openapi-generator
npm install @openapitools/openapi-generator-cli -g

openapi-generator-cli generate \
  -i zoom-api-v2.json \
  -g typescript-fetch \
  -o ./zoom-client
```
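A generated client does not obtain access tokens for you. The sketch below shows one way to request a token, assuming a Server-to-Server OAuth app that uses the `account_credentials` grant at `https://zoom.us/oauth/token`. The function names are hypothetical, and caching and refresh are left out.

```typescript
interface Credentials {
  accountId: string;
  clientId: string;
  clientSecret: string;
}

// Hypothetical helper: builds the token request without sending it.
function buildTokenRequest(creds: Credentials) {
  return {
    url: 'https://zoom.us/oauth/token', // Assumption: Server-to-Server OAuth app
    init: {
      method: 'POST',
      headers: {
        // HTTP Basic auth: base64 of "clientId:clientSecret"
        Authorization: `Basic ${btoa(`${creds.clientId}:${creds.clientSecret}`)}`,
        'Content-Type': 'application/x-www-form-urlencoded',
      },
      body: new URLSearchParams({
        grant_type: 'account_credentials',
        account_id: creds.accountId,
      }).toString(),
    },
  };
}

// Hypothetical helper: sends the request and returns the bearer token.
async function getAccessToken(creds: Credentials): Promise<string> {
  const { url, init } = buildTokenRequest(creds);
  const res = await fetch(url, init);
  if (!res.ok) throw new Error(`Token request failed with status ${res.status}`);
  const data = (await res.json()) as { access_token: string };
  return data.access_token;
}
```

The token then goes in an `Authorization: Bearer` header on each API call. The `typescript-fetch` output typically accepts default headers through its generated `Configuration` class, but confirm the option names in `./zoom-client` for your generator version.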

### Generate Python Client

```bash
openapi-generator-cli generate \
  -i zoom-api-v2.json \
  -g python \
  -o ./zoom-client-python
```

### Known Issues with Code Generation

The Zoom OpenAPI specs have known defects that can break code generation or produce incomplete clients:

| Issue | Workaround |
|-------|------------|
| Enum type mismatches | Manually fix integer/string enum definitions |
| Missing required fields | Add required fields to generated models |
| Invalid syntax | Validate and fix JSON before generation |
| Outdated endpoints | Supplement with manual API calls for new endpoints |
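The enum workaround can be partly scripted. This minimal sketch assumes the declared `type` is correct and coerces the `enum` values to match it; review the result, since in some schemas the `type` may be the wrong half. `fixEnumTypes` and the sample schema are hypothetical.

```typescript
// Hypothetical helper: rewrites mismatched enum values in place and
// returns how many values were changed.
function fixEnumTypes(node: unknown): number {
  if (typeof node !== 'object' || node === null) return 0;

  const obj = node as Record<string, unknown>;
  const values = obj.enum;
  let fixed = 0;

  if (Array.isArray(values)) {
    obj.enum = values.map((value: unknown) => {
      // "1" under `type: integer` becomes 1; non-numeric strings are left alone.
      if (obj.type === 'integer' && typeof value === 'string' && /^-?\d+$/.test(value)) {
        fixed++;
        return Number(value);
      }
      // 1 under `type: string` becomes "1".
      if (obj.type === 'string' && typeof value === 'number') {
        fixed++;
        return String(value);
      }
      return value;
    });
  }

  // Object.values also walks arrays, so nested schemas and parameters are visited.
  for (const child of Object.values(obj)) {
    fixed += fixEnumTypes(child);
  }
  return fixed;
}

// Illustrative schema fragment with both kinds of mismatch.
const schema = {
  properties: {
    type: { type: 'integer', enum: ['1', '2'] as unknown[] },
    level: { type: 'string', enum: [0, 'high'] as unknown[] },
  },
};

console.log(fixEnumTypes(schema)); // 3
```

Patching the spec rather than the generated models means the fix survives regeneration.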

## Postman Collection

For interactive API exploration, Zoom provides a Postman collection:

- **Postman Collection**: https://marketplace.zoom.us/docs/api-reference/postman

To import it into Postman:

1. Open Postman.
2. Click **Import**.
3. Enter the URL: https://www.postman.com/zoom-developer/zoom-developer-api

## API Reference Documentation

For the most up-to-date API documentation, use the official reference:

- **REST API Reference**: https://developers.zoom.us/docs/api/rest/reference/zoom-api/methods/
- **API Changelog**: https://developers.zoom.us/changelog/

## Resources

- [Zoom Rivet (Official SDK)](https://github.com/zoom/rivet-javascript)
- [OpenAPI Generator](https://openapi-generator.tech/)
- [Swagger Editor](https://editor.swagger.io/)
- [Postman Collection](https://marketplace.zoom.us/docs/api-reference/postman)
