# Zoom Phone API

Authoritative endpoint inventory for Zoom Phone. This file mirrors the official Zoom API Hub OpenAPI document for this product area.

## Canonical Source

- OpenAPI JSON: https://developers.zoom.us/api-hub/phone/methods/endpoints.json
- Base URL: `https://api.zoom.us/v2`
- Authentication details: [authentication.md](authentication.md)
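
A full request URL is the base URL plus a path template with its `{placeholders}` filled in. The minimal sketch below builds such a request without sending it. The `build_request` helper and the sample ID are hypothetical, and the `Authorization: Bearer` header assumes an OAuth access token (see [authentication.md](authentication.md) for how to obtain one).

```python
import re
from urllib.parse import quote, urlencode
from urllib.request import Request

BASE_URL = "https://api.zoom.us/v2"


def build_request(method, template, token, path_params=None, query=None):
    """Hypothetical helper: turn a path template into an unsent Request."""
    params = path_params or {}

    def fill(match):
        # Raises KeyError if a placeholder has no value; percent-encodes the value.
        return quote(str(params[match.group(1)]), safe="")

    url = BASE_URL + re.sub(r"\{(\w+)\}", fill, template)
    if query:
        url += "?" + urlencode(query)
    # Assumption: the token is an OAuth access token sent as a Bearer credential.
    return Request(url, method=method, headers={"Authorization": f"Bearer {token}"})


request = build_request(
    "GET",
    "/phone/call_queues/{callQueueId}/members",
    token="ACCESS_TOKEN",
    path_params={"callQueueId": "example-queue-id"},  # hypothetical ID
)
print(request.get_method(), request.full_url)
```

Placeholder names must match the template exactly. They are not uniform across the API: the Dashboard endpoints use both `{callId}` and `{call_id}`.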

## Notes

- Endpoint methods and paths below are generated from the official Zoom API Hub `paths` object.
- Scopes are defined per operation and are often granular. Check the operation's API Hub page for the exact scopes before implementing a call.
- Use this file for endpoint discovery and inventory. Use `../examples/` for orchestration patterns, not as the canonical source of path names.
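
As a rough illustration of how rows like these can be derived from the `paths` object, the sketch below groups operations by tag and renders table rows. It is not the generator used for this file. It assumes a standard OpenAPI layout (`tags`, `summary`, `operationId` on each operation) and files each operation under its first tag; `table_rows` and the `Untagged` fallback are hypothetical names.

```python
from collections import defaultdict

# Alphabetical, matching the method order used within each path in the tables.
HTTP_METHODS = ("delete", "get", "patch", "post", "put")


def table_rows(spec):
    """Hypothetical helper: map each tag to its markdown table rows."""
    rows = defaultdict(list)
    for path, item in sorted(spec["paths"].items()):
        # Looking up known methods skips path-level keys such as "parameters".
        for method in HTTP_METHODS:
            op = item.get(method)
            if op is None:
                continue
            # Assumption: the first tag decides the section.
            tag = (op.get("tags") or ["Untagged"])[0]
            summary = op.get("summary", "")
            op_id = op.get("operationId", "")
            rows[tag].append(f"| {method.upper()} | `{path}` | {summary} | `{op_id}` |")
    return dict(rows)


# Small stand-in for the downloaded endpoints.json.
sample_spec = {
    "paths": {
        "/phone/plans": {
            "get": {
                "tags": ["Phone Plans"],
                "summary": "List plan information",
                "operationId": "listPhonePlans",
            }
        }
    }
}
print(table_rows(sample_spec)["Phone Plans"][0])
```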

## Coverage

| Metric | Value |
|--------|-------|
| Endpoint operations | 354 |
| Path templates | 213 |
| Tags | 47 |
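
These counts make a quick drift check against a freshly downloaded OpenAPI JSON. The sketch below assumes that an operation is one HTTP method under one path, that path templates are the keys of `paths`, and that tags are the distinct tags found on operations; the `coverage` helper is hypothetical.

```python
HTTP_METHODS = {"delete", "get", "patch", "post", "put"}

# Values recorded in the Coverage table.
RECORDED = {"operations": 354, "paths": 213, "tags": 47}


def coverage(spec):
    """Hypothetical helper: count operations, path templates, and tags."""
    operations = [
        op
        for item in spec["paths"].values()
        for method, op in item.items()
        if method in HTTP_METHODS  # ignore path-level keys such as "parameters"
    ]
    # Assumption: the tag count is the set of tags used by operations.
    tags = {tag for op in operations for tag in op.get("tags", [])}
    return {"operations": len(operations), "paths": len(spec["paths"]), "tags": len(tags)}


# Small stand-in for endpoints.json, built from paths listed in this file.
sample_spec = {
    "paths": {
        "/phone/billing_accounts": {"get": {"tags": ["Billing Account"]}},
        "/phone/auto_receptionists/{autoReceptionistId}/ivr": {
            "parameters": [],
            "get": {"tags": ["IVR"]},
            "patch": {"tags": ["IVR"]},
        },
    }
}
counts = coverage(sample_spec)
print(counts, "matches recorded values:", counts == RECORDED)
```

If the counts from the live document differ from the recorded values, the inventory likely needs regenerating. Matching counts do not rule out a renamed path.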

## Tag Index

| Tag | Operations |
|-----|------------|
| Accounts | 4 |
| Alerts | 5 |
| Audio Library | 6 |
| Auto Receptionists | 13 |
| Billing Account | 2 |
| Blocked List | 5 |
| Call Handling | 4 |
| Call Logs | 15 |
| Call Queues | 17 |
| Carrier Reseller | 4 |
| Common Areas | 17 |
| Dashboard | 11 |
| Device Line Keys | 2 |
| Dial by Name Directory | 6 |
| Emergency Addresses | 5 |
| Emergency Service Locations | 6 |
| External Contacts | 5 |
| Fax | 8 |
| Firmware Update Rules | 6 |
| Group Call Pickup | 8 |
| Groups | 3 |
| Inbound Blocked List | 10 |
| IVR | 2 |
| Line Keys | 3 |
| Monitoring Groups | 9 |
| Outbound Calling | 24 |
| Phone Devices | 11 |
| Phone Numbers | 8 |
| Phone Plans | 2 |
| Phone Roles | 11 |
| Private Directory | 4 |
| Provider Exchange | 5 |
| Provision Templates | 5 |
| Recordings | 8 |
| Reports | 4 |
| Routing Rules | 5 |
| Setting Templates | 4 |
| Settings | 8 |
| Shared Line Appearance | 1 |
| Shared Line Group | 16 |
| Sites | 12 |
| SMS | 7 |
| SMS Campaign | 7 |
| SMS Consent | 1 |
| Users | 18 |
| Voicemails | 7 |
| Zoom Rooms | 10 |

## Endpoints by Tag

### Accounts

| Method | Endpoint | Summary | Operation ID |
|--------|----------|---------|-------------|
| GET | `/phone/account_settings` | List an account's Zoom Phone settings | `listZoomPhoneAccountSettings` |
| DELETE | `/phone/outbound_caller_id/customized_numbers` | Delete phone numbers for an account's customized outbound caller ID | `deleteOutboundCallerNumbers` |
| GET | `/phone/outbound_caller_id/customized_numbers` | List an account's customized outbound caller ID phone numbers | `listCustomizeOutboundCallerNumbers` |
| POST | `/phone/outbound_caller_id/customized_numbers` | Add phone numbers for an account's customized outbound caller ID | `addOutboundCallerNumbers` |

### Alerts

| Method | Endpoint | Summary | Operation ID |
|--------|----------|---------|-------------|
| GET | `/phone/alert_settings` | List alert settings with paging query | `ListAlertSettingsWithPagingQuery` |
| POST | `/phone/alert_settings` | Add an alert setting | `AddAnAlertSetting` |
| DELETE | `/phone/alert_settings/{alertSettingId}` | Delete an alert setting | `DeleteAnAlertSetting` |
| GET | `/phone/alert_settings/{alertSettingId}` | Get alert setting details | `GetAlertSettingDetails` |
| PATCH | `/phone/alert_settings/{alertSettingId}` | Update an alert setting | `UpdateAnAlertSetting` |

### Audio Library

| Method | Endpoint | Summary | Operation ID |
|--------|----------|---------|-------------|
| DELETE | `/phone/audios/{audioId}` | Delete an audio item | `DeleteAudioItem` |
| GET | `/phone/audios/{audioId}` | Get an audio item | `GetAudioItem` |
| PATCH | `/phone/audios/{audioId}` | Update an audio item | `UpdateAudioItem` |
| GET | `/phone/users/{userId}/audios` | List audio items | `ListAudioItems` |
| POST | `/phone/users/{userId}/audios` | Add an audio item for text-to-speech conversion | `AddAnAudio` |
| POST | `/phone/users/{userId}/audios/batch` | Add audio items | `AddAudioItem` |

### Auto Receptionists

| Method | Endpoint | Summary | Operation ID |
|--------|----------|---------|-------------|
| GET | `/phone/auto_receptionists` | List auto receptionists | `listAutoReceptionists` |
| POST | `/phone/auto_receptionists` | Add an auto receptionist | `addAutoReceptionist` |
| DELETE | `/phone/auto_receptionists/{autoReceptionistId}` | Delete a non-primary auto receptionist | `deleteAutoReceptionist` |
| GET | `/phone/auto_receptionists/{autoReceptionistId}` | Get an auto receptionist | `getAutoReceptionistDetail` |
| PATCH | `/phone/auto_receptionists/{autoReceptionistId}` | Update an auto receptionist | `updateAutoReceptionist` |
| DELETE | `/phone/auto_receptionists/{autoReceptionistId}/phone_numbers` | Unassign all phone numbers | `unassignAllPhoneNumsAutoReceptionist` |
| POST | `/phone/auto_receptionists/{autoReceptionistId}/phone_numbers` | Assign phone numbers | `assignPhoneNumbersAutoReceptionist` |
| DELETE | `/phone/auto_receptionists/{autoReceptionistId}/phone_numbers/{phoneNumberId}` | Unassign a phone number | `unassignAPhoneNumAutoReceptionist` |
| GET | `/phone/auto_receptionists/{autoReceptionistId}/policies` | Get an auto receptionist policy | `getAutoReceptionistsPolicy` |
| PATCH | `/phone/auto_receptionists/{autoReceptionistId}/policies` | Update an auto receptionist policy | `updateAutoReceptionistPolicy` |
| DELETE | `/phone/auto_receptionists/{autoReceptionistId}/policies/{policyType}` | Delete a policy subsetting | `DeletePolicy` |
| PATCH | `/phone/auto_receptionists/{autoReceptionistId}/policies/{policyType}` | Update a policy subsetting | `updatePolicy` |
| POST | `/phone/auto_receptionists/{autoReceptionistId}/policies/{policyType}` | Add a policy subsetting | `AddPolicy` |

### Billing Account

| Method | Endpoint | Summary | Operation ID |
|--------|----------|---------|-------------|
| GET | `/phone/billing_accounts` | List billing accounts | `listBillingAccount` |
| GET | `/phone/billing_accounts/{billingAccountId}` | Get billing account details | `GetABillingAccount` |

### Blocked List

| Method | Endpoint | Summary | Operation ID |
|--------|----------|---------|-------------|
| GET | `/phone/blocked_list` | List blocked lists | `listBlockedList` |
| POST | `/phone/blocked_list` | Create a blocked list | `addAnumberToBlockedList` |
| DELETE | `/phone/blocked_list/{blockedListId}` | Delete a blocked list | `deleteABlockedList` |
| GET | `/phone/blocked_list/{blockedListId}` | Get blocked list details | `getABlockedList` |
| PATCH | `/phone/blocked_list/{blockedListId}` | Update a blocked list | `updateBlockedList` |

### Call Handling

| Method | Endpoint | Summary | Operation ID |
|--------|----------|---------|-------------|
| GET | `/phone/extension/{extensionId}/call_handling/settings` | Get call handling settings | `getCallHandling` |
| DELETE | `/phone/extension/{extensionId}/call_handling/settings/{settingType}` | Delete a call handling setting | `deleteCallHandling` |
| PATCH | `/phone/extension/{extensionId}/call_handling/settings/{settingType}` | Update a call handling setting | `updateCallHandling` |
| POST | `/phone/extension/{extensionId}/call_handling/settings/{settingType}` | Add a call handling setting | `addCallHandling` |

### Call Logs

| Method | Endpoint | Summary | Operation ID |
|--------|----------|---------|-------------|
| GET | `/phone/call_element/{callElementId}` | Get call element | `getCallElement` |
| GET | `/phone/call_history` | Get account's call history | `accountCallHistory` |
| GET | `/phone/call_history/{callHistoryUuid}` | Get call history | `getCallPath` |
| PATCH | `/phone/call_history/{callLogId}/client_code` | Add a client code to a call history | `addClientCodeToCallHistory` |
| GET | `/phone/call_history_detail/{callHistoryId}` | Get call history detail | `getCallHistoryDetail` |
| GET | `/phone/call_logs` | Get account's call logs | `accountCallLogs` |
| GET | `/phone/call_logs/{callLogId}` | Get call log details | `getCallLogDetails` |
| PUT | `/phone/call_logs/{callLogId}/client_code` | Add a client code to a call log | `addClientCodeToCallLog` |
| GET | `/phone/user/{userId}/ai_call_summary/{aiCallSummaryId}` | Get user AI call summary detail | `getUserAICallSummary` |
| GET | `/phone/users/{userId}/call_history` | Get user's call history | `phoneUserCallHistory` |
| GET | `/phone/users/{userId}/call_history/sync` | Sync user's call history | `syncUserCallHistory` |
| DELETE | `/phone/users/{userId}/call_history/{callLogId}` | Delete a user's call history | `deleteUserCallHistory` |
| GET | `/phone/users/{userId}/call_logs` | Get user's call logs | `phoneUserCallLogs` |
| GET | `/phone/users/{userId}/call_logs/sync` | Sync user's call logs | `syncUserCallLogs` |
| DELETE | `/phone/users/{userId}/call_logs/{callLogId}` | Delete a user's call log | `deleteCallLog` |
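
List endpoints such as `/phone/call_history` can return more records than fit in one response. The sketch below uses token-based paging through a `next_page_token` field, sent back as a query parameter of the same name, along with the `page_size` parameter. The `records` key is a placeholder for the operation's array field; `paginate` and `fake_fetch` are hypothetical.

```python
def paginate(fetch, path, items_key, query=None):
    """Hypothetical helper: yield items from every page of a list endpoint.

    fetch(path, params) must return the decoded JSON body as a dict.
    """
    params = dict(query or {})
    while True:
        page = fetch(path, params)
        yield from page.get(items_key, [])
        # An empty or missing token marks the last page.
        token = page.get("next_page_token")
        if not token:
            return
        params = {**params, "next_page_token": token}


def fake_fetch(path, params):
    """Stand-in for an authenticated HTTP GET; serves two canned pages."""
    # "records" is a placeholder for the operation's real array field.
    if params.get("next_page_token") == "page-2":
        return {"records": [{"id": "c"}], "next_page_token": ""}
    return {"records": [{"id": "a"}, {"id": "b"}], "next_page_token": "page-2"}


calls = list(paginate(fake_fetch, "/phone/call_history", "records", {"page_size": 2}))
print([call["id"] for call in calls])
```

Passing `fetch` as an argument keeps the paging logic independent of the HTTP client and token handling.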

### Call Queues

| Method | Endpoint | Summary | Operation ID |
|--------|----------|---------|-------------|
| GET | `/phone/call_queue_analytics` | List call queue analytics | `callqueueanalytics` |
| GET | `/phone/call_queues` | List call queues | `listCallQueues` |
| POST | `/phone/call_queues` | Create a call queue | `createCallQueue` |
| DELETE | `/phone/call_queues/{callQueueId}` | Delete a call queue | `deleteACallQueue` |
| GET | `/phone/call_queues/{callQueueId}` | Get call queue details | `getACallQueue` |
| PATCH | `/phone/call_queues/{callQueueId}` | Update call queue details | `updateCallQueue` |
| DELETE | `/phone/call_queues/{callQueueId}/members` | Unassign all members | `unassignAllMembers` |
| GET | `/phone/call_queues/{callQueueId}/members` | List call queue members | `listCallQueueMembers` |
| POST | `/phone/call_queues/{callQueueId}/members` | Add members to a call queue | `addMembersToCallQueue` |
| DELETE | `/phone/call_queues/{callQueueId}/members/{memberId}` | Unassign a member | `unassignMemberFromCallQueue` |
| DELETE | `/phone/call_queues/{callQueueId}/phone_numbers` | Unassign all phone numbers | `unassignAPhoneNumCallQueue` |
| POST | `/phone/call_queues/{callQueueId}/phone_numbers` | Assign numbers to a call queue | `assignPhoneToCallQueue` |
| DELETE | `/phone/call_queues/{callQueueId}/phone_numbers/{phoneNumberId}` | Unassign a phone number | `unAssignPhoneNumCallQueue` |
| DELETE | `/phone/call_queues/{callQueueId}/policies/{policyType}` | Delete a CQ policy setting | `removeCQPolicySubSetting` |
| PATCH | `/phone/call_queues/{callQueueId}/policies/{policyType}` | Update a call queue's policy subsetting | `updateCQPolicySubSetting` |
| POST | `/phone/call_queues/{callQueueId}/policies/{policyType}` | Add a policy subsetting to a call queue | `addCQPolicySubSetting` |
| GET | `/phone/call_queues/{callQueueId}/recordings` | Get call queue recordings | `getCallQueueRecordings` |

### Carrier Reseller

| Method | Endpoint | Summary | Operation ID |
|--------|----------|---------|-------------|
| GET | `/phone/carrier_reseller/numbers` | List phone numbers | `listCRPhoneNumbers` |
| PATCH | `/phone/carrier_reseller/numbers` | Activate phone numbers | `activeCRPhoneNumbers` |
| POST | `/phone/carrier_reseller/numbers` | Create phone numbers | `createCRPhoneNumbers` |
| DELETE | `/phone/carrier_reseller/numbers/{number}` | Delete a phone number | `deleteCRPhoneNumber` |

### Common Areas

| Method | Endpoint | Summary | Operation ID |
|--------|----------|---------|-------------|
| GET | `/phone/common_areas` | List common areas | `listCommonAreas` |
| POST | `/phone/common_areas` | Add a common area | `addCommonArea` |
| POST | `/phone/common_areas/activation_code` | Generate activation codes for common areas | `Generateactivationcodesforcommonareas` |
| GET | `/phone/common_areas/activation_codes` | List activation codes | `listActivationCodes` |
| POST | `/phone/common_areas/template_id/{templateId}` | Apply template to common areas | `ApplyTemplatetoCommonAreas` |
| DELETE | `/phone/common_areas/{commonAreaId}` | Delete a common area | `deleteCommonArea` |
| GET | `/phone/common_areas/{commonAreaId}` | Get common area details | `getACommonArea` |
| PATCH | `/phone/common_areas/{commonAreaId}` | Update common area | `updateCommonArea` |
| POST | `/phone/common_areas/{commonAreaId}/calling_plans` | Assign calling plans to a common area | `assignCallingPlansToCommonArea` |
| DELETE | `/phone/common_areas/{commonAreaId}/calling_plans/{type}` | Unassign a calling plan from the common area | `unassignCallingPlansFromCommonArea` |
| POST | `/phone/common_areas/{commonAreaId}/phone_numbers` | Assign phone numbers to a common area | `assignPhoneNumbersToCommonArea` |
| DELETE | `/phone/common_areas/{commonAreaId}/phone_numbers/{phoneNumberId}` | Unassign phone numbers from common area | `unassignPhoneNumbersFromCommonArea` |
| PATCH | `/phone/common_areas/{commonAreaId}/pin_code` | Update common area PIN code | `UpdateCommonAreaPinCode` |
| GET | `/phone/common_areas/{commonAreaId}/settings` | Get common area settings | `getCommonAreaSettings` |
| DELETE | `/phone/common_areas/{commonAreaId}/settings/{settingType}` | Delete common area setting | `deleteCommonAreaSetting` |
| PATCH | `/phone/common_areas/{commonAreaId}/settings/{settingType}` | Update common area setting | `UpdateCommonAreaSetting` |
| POST | `/phone/common_areas/{commonAreaId}/settings/{settingType}` | Add common area setting | `AddCommonAreaSetting` |

### Dashboard

| Method | Endpoint | Summary | Operation ID |
|--------|----------|---------|-------------|
| GET | `/phone/metrics/call_logs` | List call logs | `listCallLogsMetrics` |
| GET | `/phone/metrics/call_logs/{callId}/qos` | Get call QoS | `getCallQoS` |
| GET | `/phone/metrics/call_logs/{call_id}` | Get call details from call log | `getCallLogMetricsDetails` |
| GET | `/phone/metrics/emergency_services/default_emergency_address/users` | List default emergency address users | `listUserDefaultEmergencyAddress` |
| GET | `/phone/metrics/emergency_services/detectable_personal_location/users` | List detectable personal location users | `listUserDetectablePersonalLocation` |
| GET | `/phone/metrics/emergency_services/location_sharing_permission/users` | List users' permission for location sharing | `listUserLocationSharingPermission` |
| GET | `/phone/metrics/emergency_services/nomadic_emergency_services/users` | List nomadic emergency services users | `listUserNomadicEmergencyServices` |
| GET | `/phone/metrics/emergency_services/realtime_location/devices` | List real-time location for IP phones | `listPhoneRealtimelocation` |
| GET | `/phone/metrics/emergency_services/realtime_location/users` | List real-time location for users | `listUserRealtimeLocation` |
| GET | `/phone/metrics/location_tracking` | List tracked locations | `listTrackedLocations` |
| GET | `/phone/metrics/past_calls` | List past call metrics | `listPastCallMetrics` |

### Device Line Keys

| Method | Endpoint | Summary | Operation ID |
|--------|----------|---------|-------------|
| GET | `/phone/devices/{deviceId}/line_keys` | Get device line keys information | `listDeviceLineKeySetting` |
| PATCH | `/phone/devices/{deviceId}/line_keys` | Batch update device line key position | `batchUpdateDeviceLineKeySetting` |

### Dial by Name Directory

| Method | Endpoint | Summary | Operation ID |
|--------|----------|---------|-------------|
| DELETE | `/phone/dial_by_name_directory/extensions` | Delete users from a directory | `DeleteUsersFromDirectory` |
| GET | `/phone/dial_by_name_directory/extensions` | List users in directory | `ListUsersFromDirectory` |
| POST | `/phone/dial_by_name_directory/extensions` | Add users to a directory | `AddUsersToDirectory` |
| DELETE | `/phone/sites/{siteId}/dial_by_name_directory/extensions` | Delete users from a directory of a site | `DeleteUsersFromDirectoryBySite` |
| GET | `/phone/sites/{siteId}/dial_by_name_directory/extensions` | List users in a directory by site | `ListUsersFromDirectoryBySite` |
| POST | `/phone/sites/{siteId}/dial_by_name_directory/extensions` | Add users to a directory of a site | `AddUsersToDirectoryBySite` |

### Emergency Addresses

| Method | Endpoint | Summary | Operation ID |
|--------|----------|---------|-------------|
| GET | `/phone/emergency_addresses` | List emergency addresses | `listEmergencyAddresses` |
| POST | `/phone/emergency_addresses` | Add an emergency address | `addEmergencyAddress` |
| DELETE | `/phone/emergency_addresses/{emergencyAddressId}` | Delete an emergency address | `deleteEmergencyAddress` |
| GET | `/phone/emergency_addresses/{emergencyAddressId}` | Get emergency address details | `getEmergencyAddress` |
| PATCH | `/phone/emergency_addresses/{emergencyAddressId}` | Update an emergency address | `updateEmergencyAddress` |

### Emergency Service Locations

| Method | Endpoint | Summary | Operation ID |
|--------|----------|---------|-------------|
| POST | `/phone/batch_locations` | Batch add emergency service locations | `batchAddLocations` |
| GET | `/phone/locations` | List emergency service locations | `listLocations` |
| POST | `/phone/locations` | Add an emergency service location | `addLocation` |
| DELETE | `/phone/locations/{locationId}` | Delete an emergency location | `deleteLocation` |
| GET | `/phone/locations/{locationId}` | Get emergency service location details | `getLocation` |
| PATCH | `/phone/locations/{locationId}` | Update emergency service location | `updateLocation` |

### External Contacts

| Method | Endpoint | Summary | Operation ID |
|--------|----------|---------|-------------|
| GET | `/phone/external_contacts` | List external contacts | `listExternalContacts` |
| POST | `/phone/external_contacts` | Add an external contact | `addExternalContact` |
| DELETE | `/phone/external_contacts/{externalContactId}` | Delete an external contact | `deleteAExternalContact` |
| GET | `/phone/external_contacts/{externalContactId}` | Get external contact details | `getAExternalContact` |
| PATCH | `/phone/external_contacts/{externalContactId}` | Update external contact | `updateExternalContact` |

### Fax

| Method | Endpoint | Summary | Operation ID |
|--------|----------|---------|-------------|
| POST | `/fax/files` | Upload fax file | `UploadFaxFiles` |
| GET | `/phone/extension/{extensionId}/fax/logs` | Get extension's fax logs | `Getuser'sfaxlogs` |
| POST | `/phone/fax/documents` | Send fax | `SendEFax` |
| GET | `/phone/fax/logs` | Get account's fax logs | `GetAccount'sFaxLogs` |
| DELETE | `/phone/fax/logs/{faxLogId}` | Delete fax log | `DeleteFaxLog` |
| GET | `/phone/fax/logs/{faxLogId}` | Get fax log details | `GetFaxLogDetails` |
| PATCH | `/phone/fax/logs/{faxLogId}` | Update fax log read status | `UpdateFaxLogReadStatus` |
| GET | `/phone/fax/logs/{faxLogId}/file/{fileId}` | Download fax file | `Downloadfaxfile` |
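
Two Fax operation IDs, `Getuser'sfaxlogs` and `GetAccount'sFaxLogs`, contain apostrophes, so they cannot be used directly as method names in most languages. A minimal sketch of one way to normalize them for client code follows; the `to_method_name` helper and its naming rule are assumptions, not a Zoom convention.

```python
import re


def to_method_name(operation_id):
    """Hypothetical helper: derive an identifier from an operation ID."""
    # Drop every character that is not an ASCII letter, digit, or underscore.
    cleaned = re.sub(r"[^A-Za-z0-9_]", "", operation_id)
    if not cleaned.isidentifier():
        raise ValueError(f"cannot derive a method name from {operation_id!r}")
    # Assumption: lowercase the first letter so mixed-case IDs look uniform.
    return cleaned[0].lower() + cleaned[1:]


# Keep the original ID as the lookup key so it still matches the OpenAPI document.
fax_ids = ["Getuser'sfaxlogs", "GetAccount'sFaxLogs", "SendEFax"]
method_names = {op_id: to_method_name(op_id) for op_id in fax_ids}
print(method_names)
```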

### Firmware Update Rules

| Method | Endpoint | Summary | Operation ID |
|--------|----------|---------|-------------|
| GET | `/phone/firmware_update_rules` | List firmware update rules | `ListFirmwareRules` |
| POST | `/phone/firmware_update_rules` | Add a firmware update rule | `AddFirmwareRule` |
| DELETE | `/phone/firmware_update_rules/{ruleId}` | Delete firmware update rule | `DeleteFirmwareUpdateRule` |
| GET | `/phone/firmware_update_rules/{ruleId}` | Get firmware update rule information | `GetFirmwareRuleDetail` |
| PATCH | `/phone/firmware_update_rules/{ruleId}` | Update firmware update rule | `UpdateFirmwareRule` |
| GET | `/phone/firmwares` | List updatable firmwares | `ListFirmwares` |

### Group Call Pickup

| Method | Endpoint | Summary | Operation ID |
|--------|----------|---------|-------------|
| GET | `/phone/group_call_pickup` | List group call pickup objects | `listGCP` |
| POST | `/phone/group_call_pickup` | Add a group call pickup object | `addGCP` |
| DELETE | `/phone/group_call_pickup/{groupId}` | Delete group call pickup objects | `deleteGCP` |
| GET | `/phone/group_call_pickup/{groupId}` | Get call pickup group by ID | `GetGCP` |
| PATCH | `/phone/group_call_pickup/{groupId}` | Update the group call pickup information | `updateGCP` |
| GET | `/phone/group_call_pickup/{groupId}/members` | List call pickup group members | `listGCPMembers` |
| POST | `/phone/group_call_pickup/{groupId}/members` | Add members to a call pickup group | `addGCPMembers` |
| DELETE | `/phone/group_call_pickup/{groupId}/members/{extensionId}` | Remove members from call pickup group | `removeGCPMembers` |

### Groups

| Method | Endpoint | Summary | Operation ID |
|--------|----------|---------|-------------|
| GET | `/phone/groups/{groupId}/policies/{policyType}` | Get group policy details | `GetGroupPolicyDetails` |
| PATCH | `/phone/groups/{groupId}/policies/{policyType}` | Update group policy | `updateGroupPolicy` |
| GET | `/phone/groups/{groupId}/settings` | Get group phone settings | `getGroupPhoneSettings` |

### Inbound Blocked List

| Method | Endpoint | Summary | Operation ID |
|--------|----------|---------|-------------|
| DELETE | `/phone/extension/{extensionId}/inbound_blocked/rules` | Delete an extension's inbound block rule | `DeleteExtensiontLevelInboundBlockRules` |
| GET | `/phone/extension/{extensionId}/inbound_blocked/rules` | List an extension's inbound block rules | `ListExtensionLevelInboundBlockRules` |
| POST | `/phone/extension/{extensionId}/inbound_blocked/rules` | Add an extension's inbound block rule | `AddExtensiontLevelInboundBlockRules` |
| DELETE | `/phone/inbound_blocked/extension_rules/statistics` | Delete an account's inbound blocked statistics | `DeleteAccountLevelInboundBlockedStatistics` |
| GET | `/phone/inbound_blocked/extension_rules/statistics` | List an account's inbound blocked statistics | `ListAccountLevelInboundBlockedStatistics` |
| PATCH | `/phone/inbound_blocked/extension_rules/statistics/blocked_for_all` | Mark a phone number as blocked for all extensions | `MarkPhoneNumberAsBlockedForAllExtensions` |
| DELETE | `/phone/inbound_blocked/rules` | Delete an account's inbound block rule | `DeleteAccountLevelInboundBlockRules` |
| GET | `/phone/inbound_blocked/rules` | List an account's inbound block rules | `ListAccountLevelInboundBlockRules` |
| POST | `/phone/inbound_blocked/rules` | Add an account's inbound block rule | `AddAccountLevelInboundBlockRules` |
| PATCH | `/phone/inbound_blocked/rules/{blockedRuleId}` | Update an account's inbound block rule | `UpdateAccountLevelInboundBlockRule` |

### IVR

| Method | Endpoint | Summary | Operation ID |
|--------|----------|---------|-------------|
| GET | `/phone/auto_receptionists/{autoReceptionistId}/ivr` | Get auto receptionist IVR | `getAutoReceptionistIVR` |
| PATCH | `/phone/auto_receptionists/{autoReceptionistId}/ivr` | Update auto receptionist IVR | `updateAutoReceptionistIVR` |

### Line Keys

| Method | Endpoint | Summary | Operation ID |
|--------|----------|---------|-------------|
| GET | `/phone/extension/{extensionId}/line_keys` | Get line key position and settings information | `listLineKeySetting` |
| PATCH | `/phone/extension/{extensionId}/line_keys` | Batch update line key position and settings information | `BatchUpdateLineKeySetting` |
| DELETE | `/phone/extension/{extensionId}/line_keys/{lineKeyId}` | Delete a line key setting | `DeleteLineKey` |

### Monitoring Groups

| Method | Endpoint | Summary | Operation ID |
|--------|----------|---------|-------------|
| GET | `/phone/monitoring_groups` | Get a list of monitoring groups on an account | `listMonitoringGroup` |
| POST | `/phone/monitoring_groups` | Create a monitoring group | `createMonitoringGroup` |
| DELETE | `/phone/monitoring_groups/{monitoringGroupId}` | Delete a monitoring group | `deleteMonitoringGroup` |
| GET | `/phone/monitoring_groups/{monitoringGroupId}` | Get monitoring group by ID | `getMonitoringGroupById` |
| PATCH | `/phone/monitoring_groups/{monitoringGroupId}` | Update a monitoring group | `updateMonitoringGroup` |
| DELETE | `/phone/monitoring_groups/{monitoringGroupId}/monitor_members` | Remove all monitors or monitored members from a monitoring group | `removeMembers` |
| GET | `/phone/monitoring_groups/{monitoringGroupId}/monitor_members` | Get members of a monitoring group | `listMembers` |
| POST | `/phone/monitoring_groups/{monitoringGroupId}/monitor_members` | Add members to a monitoring group | `addMembers` |
| DELETE | `/phone/monitoring_groups/{monitoringGroupId}/monitor_members/{memberExtensionId}` | Remove a member from a monitoring group | `removeMember` |

### Outbound Calling

| Method | Endpoint | Summary | Operation ID |
|--------|----------|---------|-------------|
| GET | `/phone/common_areas/{commonAreaId}/outbound_calling/countries_regions` | Get common area level outbound calling countries and regions | `GetCommonAreaOutboundCallingCountriesAndRegions` |
| PATCH | `/phone/common_areas/{commonAreaId}/outbound_calling/countries_regions` | Update common area level outbound calling countries or regions | `UpdateCommonAreaOutboundCallingCountriesOrRegions` |
| GET | `/phone/common_areas/{commonAreaId}/outbound_calling/exception_rules` | List common area level outbound calling exception rules | `listCommonAreaOutboundCallingExceptionRule` |
| POST | `/phone/common_areas/{commonAreaId}/outbound_calling/exception_rules` | Add common area level outbound calling exception rule | `AddCommonAreaOutboundCallingExceptionRule` |
| DELETE | `/phone/common_areas/{commonAreaId}/outbound_calling/exception_rules/{exceptionRuleId}` | Delete common area level outbound calling exception rule | `deleteCommonAreaOutboundCallingExceptionRule` |
| PATCH | `/phone/common_areas/{commonAreaId}/outbound_calling/exception_rules/{exceptionRuleId}` | Update common area level outbound calling exception rule | `UpdateCommonAreaOutboundCallingExceptionRule` |
| GET | `/phone/outbound_calling/countries_regions` | Get account level outbound calling countries and regions | `GetAccountOutboundCallingCountriesAndRegions` |
| PATCH | `/phone/outbound_calling/countries_regions` | Update account level outbound calling countries or regions | `UpdateAccountOutboundCallingCountriesOrRegions` |
| GET | `/phone/outbound_calling/exception_rules` | List account level outbound calling exception rules | `listAccountOutboundCallingExceptionRule` |
| POST | `/phone/outbound_calling/exception_rules` | Add account level outbound calling exception rule | `AddAccountOutboundCallingExceptionRule` |
| DELETE | `/phone/outbound_calling/exception_rules/{exceptionRuleId}` | Delete account level outbound calling exception rule | `deleteAccountOutboundCallingExceptionRule` |
| PATCH | `/phone/outbound_calling/exception_rules/{exceptionRuleId}` | Update account level outbound calling exception rule | `UpdateAccountOutboundCallingExceptionRule` |
| GET | `/phone/sites/{siteId}/outbound_calling/countries_regions` | Get site level outbound calling countries and regions | `GetSiteOutboundCallingCountriesAndRegions` |
| PATCH | `/phone/sites/{siteId}/outbound_calling/countries_regions` | Update site level outbound calling countries or regions | `UpdateSiteOutboundCallingCountriesOrRegions` |
| GET | `/phone/sites/{siteId}/outbound_calling/exception_rules` | List site level outbound calling exception rules | `listSiteOutboundCallingExceptionRule` |
| POST | `/phone/sites/{siteId}/outbound_calling/exception_rules` | Add site level outbound calling exception rule | `AddSiteOutboundCallingExceptionRule` |
| DELETE | `/phone/sites/{siteId}/outbound_calling/exception_rules/{exceptionRuleId}` | Delete site level outbound calling exception rule | `deleteSiteOutboundCallingExceptionRule` |
| PATCH | `/phone/sites/{siteId}/outbound_calling/exception_rules/{exceptionRuleId}` | Update site level outbound calling exception rule | `UpdateSiteOutboundCallingExceptionRule` |
| GET | `/phone/users/{userId}/outbound_calling/countries_regions` | Get user level outbound calling countries and regions | `GetUserOutboundCallingCountriesAndRegions` |
| PATCH | `/phone/users/{userId}/outbound_calling/countries_regions` | Update user level outbound calling countries or regions | `UpdateUserOutboundCallingCountriesOrRegions` |
| GET | `/phone/users/{userId}/outbound_calling/exception_rules` | List user level outbound calling exception rules | `listUserOutboundCallingExceptionRule` |
| POST | `/phone/users/{userId}/outbound_calling/exception_rules` | Add user level outbound calling exception rule | `AddUserOutboundCallingExceptionRule` |
| DELETE | `/phone/users/{userId}/outbound_calling/exception_rules/{exceptionRuleId}` | Delete user level outbound calling exception rule | `deleteUserOutboundCallingExceptionRule` |
| PATCH | `/phone/users/{userId}/outbound_calling/exception_rules/{exceptionRuleId}` | Update user level outbound calling exception rule | `UpdateUserOutboundCallingExceptionRule` |

### Phone Devices

| Method | Endpoint | Summary | Operation ID |
|--------|----------|---------|-------------|
| GET | `/phone/devices` | List devices | `listPhoneDevices` |
| POST | `/phone/devices` | Add a device | `addPhoneDevice` |
| POST | `/phone/devices/sync` | Sync deskphones | `syncPhoneDevice` |
| DELETE | `/phone/devices/{deviceId}` | Delete a device | `deleteADevice` |
| GET | `/phone/devices/{deviceId}` | Get device details | `getADevice` |
| PATCH | `/phone/devices/{deviceId}` | Update a device | `updateADevice` |
| POST | `/phone/devices/{deviceId}/extensions` | Assign an entity to a device | `addExtensionsToADevice` |
| DELETE | `/phone/devices/{deviceId}/extensions/{extensionId}` | Unassign an entity from the device | `deleteExtensionFromADevice` |
| PUT | `/phone/devices/{deviceId}/provision_templates` | Update provision template of a device | `updateProvisionTemplateToDevice` |
| POST | `/phone/devices/{deviceId}/reboot` | Reboot a desk phone | `rebootPhoneDevice` |
| GET | `/phone/smartphones` | List smartphones | `ListSmartphones` |

### Phone Numbers

| Method | Endpoint | Summary | Operation ID |
|--------|----------|---------|-------------|
| POST | `/phone/byoc_numbers` | Add BYOC phone numbers | `addBYOCNumber` |
| DELETE | `/phone/numbers` | Delete unassigned phone numbers | `deleteUnassignedPhoneNumbers` |
| GET | `/phone/numbers` | List phone numbers | `listAccountPhoneNumbers` |
| PATCH | `/phone/numbers/sites/{siteId}` | Update a site's unassigned phone numbers | `updateSiteForUnassignedPhoneNumbers` |
| GET | `/phone/numbers/{phoneNumberId}` | Get a phone number | `getPhoneNumberDetails` |
| PATCH | `/phone/numbers/{phoneNumberId}` | Update a phone number | `updatePhoneNumberDetails` |
| POST | `/phone/users/{userId}/phone_numbers` | Assign a phone number to a user | `assignPhoneNumber` |
| DELETE | `/phone/users/{userId}/phone_numbers/{phoneNumberId}` | Unassign a phone number | `UnassignPhoneNumber` |

### Phone Plans

| Method | Endpoint | Summary | Operation ID |
|--------|----------|---------|-------------|
| GET | `/phone/calling_plans` | List calling plans | `listCallingPlans` |
| GET | `/phone/plans` | List plan information | `listPhonePlans` |

### Phone Roles

| Method | Endpoint | Summary | Operation ID |
|--------|----------|---------|-------------|
| GET | `/phone/roles` | List phone roles | `ListPhoneRoles` |
| POST | `/phone/roles` | Duplicate a phone role | `DuplicatePhoneRole` |
| DELETE | `/phone/roles/{roleId}` | Delete a phone role | `DeletePhoneRole` |
| GET | `/phone/roles/{roleId}` | Get role information | `getRoleInformation` |
| PATCH | `/phone/roles/{roleId}` | Update a phone role | `UpdatePhoneRole` |
| DELETE | `/phone/roles/{roleId}/members` | Delete members in a role | `DelRoleMembers` |
| GET | `/phone/roles/{roleId}/members` | List members in a role | `ListRoleMembers` |
| POST | `/phone/roles/{roleId}/members` | Add members to roles | `AddRoleMembers` |
| DELETE | `/phone/roles/{roleId}/targets` | Delete phone role targets | `DeletePhoneRoleTargets` |
| GET | `/phone/roles/{roleId}/targets` | List phone role targets | `ListPhoneRoleTargets` |
| POST | `/phone/roles/{roleId}/targets` | Add phone role targets | `AddPhoneRoleTargets` |

### Private Directory

| Method | Endpoint | Summary | Operation ID |
|--------|----------|---------|-------------|
| GET | `/phone/private_directory/members` | List private directory members | `listPrivateDirectoryMembers` |
| POST | `/phone/private_directory/members` | Add members to a private directory | `addMembersToAPrivateDirectory` |
| DELETE | `/phone/private_directory/members/{extensionId}` | Remove a member from a private directory | `removeAMemberFromAPrivateDirectory` |
| PATCH | `/phone/private_directory/members/{extensionId}` | Update a private directory member | `updateAPrivateDirectoryMember` |

### Provider Exchange

| Method | Endpoint | Summary | Operation ID |
|--------|----------|---------|-------------|
| GET | `/phone/carrier_peering/numbers` | List carrier peering phone numbers | `listCarrierPeeringPhoneNumbers` |
| DELETE | `/phone/peering/numbers` | Remove peering phone numbers | `deletePeeringPhoneNumbers` |
| GET | `/phone/peering/numbers` | List peering phone numbers | `listPeeringPhoneNumbers` |
| PATCH | `/phone/peering/numbers` | Update peering phone numbers | `updatePeeringPhoneNumbers` |
| POST | `/phone/peering/numbers` | Add peering phone numbers | `addPeeringPhoneNumbers` |

### Provision Templates

| Method | Endpoint | Summary | Operation ID |
|--------|----------|---------|-------------|
| GET | `/phone/provision_templates` | List provision templates | `listAccountProvisionTemplate` |
| POST | `/phone/provision_templates` | Add a provision template | `addProvisionTemplate` |
| DELETE | `/phone/provision_templates/{templateId}` | Delete a provision template | `deleteProvisionTemplate` |
| GET | `/phone/provision_templates/{templateId}` | Get a provision template | `GetProvisionTemplate` |
| PATCH | `/phone/provision_templates/{templateId}` | Update a provision template | `updateProvisionTemplate` |

### Recordings

| Method | Endpoint | Summary | Operation ID |
|--------|----------|---------|-------------|
| GET | `/phone/call_logs/{id}/recordings` | Get recording by call ID | `getPhoneRecordingsByCallIdOrCallLogId` |
| GET | `/phone/recording/download/{fileId}` | Download a phone recording | `phoneDownloadRecordingFile` |
| GET | `/phone/recording_transcript/download/{recordingId}` | Download a phone recording transcript | `phoneDownloadRecordingTranscript` |
| GET | `/phone/recordings` | Get call recordings | `getPhoneRecordings` |
| DELETE | `/phone/recordings/{recordingId}` | Delete a call recording | `deleteCallRecording` |
| PATCH | `/phone/recordings/{recordingId}` | Update auto delete field | `UpdateAutoDeleteField` |
| PUT | `/phone/recordings/{recordingId}/status` | Update recording status | `UpdateRecordingStatus` |
| GET | `/phone/users/{userId}/recordings` | Get user's recordings | `phoneUserRecordings` |
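
The download path uses the singular `recording` segment and a `fileId`, unlike the plural `/phone/recordings/{recordingId}` paths. A minimal sketch of streaming a recording, assuming bearer-token auth and that the endpoint returns the file bytes; `download_recording` is a hypothetical helper name.

```python
import shutil
from urllib.parse import quote
from urllib.request import Request, urlopen

BASE_URL = "https://api.zoom.us/v2"


def download_recording(file_id, token, out, opener=urlopen):
    """Hypothetical helper: copy a recording into the writable binary stream `out`."""
    # Percent-encode the ID so reserved characters cannot alter the path.
    url = f"{BASE_URL}/phone/recording/download/{quote(file_id, safe='')}"
    request = Request(url, headers={"Authorization": f"Bearer {token}"})
    # Assumption: the response body is the raw media file.
    with opener(request) as response:
        shutil.copyfileobj(response, out)  # copies in chunks
```

Open the destination with `open(path, "wb")` and pass it as `out`; chunked copying avoids holding a long recording in memory.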

### Reports

| Method | Endpoint | Summary | Operation ID |
|--------|----------|---------|-------------|
| GET | `/phone/reports/call_charges` | Get call charges usage report | `GetCallChargesUsageReport` |
| GET | `/phone/reports/fax_charges` | Get fax charges usage report | `Getfaxchargesusagereport` |
| GET | `/phone/reports/operationlogs` | Get operation logs report | `getPSOperationLogs` |
| GET | `/phone/reports/sms_charges` | Get SMS/MMS charges usage report | `GetSMSChargesUsageReport` |

### Routing Rules

| Method | Endpoint | Summary | Operation ID |
|--------|----------|---------|-------------|
| GET | `/phone/routing_rules` | List directory backup routing rules | `listRoutingRule` |
| POST | `/phone/routing_rules` | Add directory backup routing rule | `addRoutingRule` |
| DELETE | `/phone/routing_rules/{routingRuleId}` | Delete directory backup routing rule | `deleteRoutingRule` |
| GET | `/phone/routing_rules/{routingRuleId}` | Get directory backup routing rule | `getRoutingRule` |
| PATCH | `/phone/routing_rules/{routingRuleId}` | Update directory backup routing rule | `updateRoutingRule` |

### Setting Templates

| Method | Endpoint | Summary | Operation ID |
|--------|----------|---------|-------------|
| GET | `/phone/setting_templates` | List setting templates | `listSettingTemplates` |
| POST | `/phone/setting_templates` | Add a setting template | `addSettingTemplate` |
| GET | `/phone/setting_templates/{templateId}` | Get setting template details | `getSettingTemplate` |
| PATCH | `/phone/setting_templates/{templateId}` | Update a setting template | `updateSettingTemplate` |

### Settings

| Method | Endpoint | Summary | Operation ID |
|--------|----------|---------|-------------|
| GET | `/phone/policies/{policyType}` | Get account policy details | `GetAccountPolicyDetails` |
| PATCH | `/phone/policies/{policyType}` | Update account policy | `updateAccountPolicy` |
| GET | `/phone/ported_numbers/orders` | List ported numbers | `listPortedNumbers` |
| GET | `/phone/ported_numbers/orders/{orderId}` | Get ported number details | `getPortedNumbersDetails` |
| GET | `/phone/settings` | Get phone account settings | `phoneSetting` |
| PATCH | `/phone/settings` | Update phone account settings | `updatePhoneSettings` |
| GET | `/phone/sip_groups` | List SIP groups | `listSipGroups` |
| GET | `/phone/sip_trunk/trunks` | List BYOC SIP trunks | `listBYOCSIPTrunk` |

### Shared Line Appearance

| Method | Endpoint | Summary | Operation ID |
|--------|----------|---------|-------------|
| GET | `/phone/shared_line_appearances` | List shared line appearances | `listSharedLineAppearances` |

### Shared Line Group

| Method | Endpoint | Summary | Operation ID |
|--------|----------|---------|-------------|
| GET | `/phone/shared_line_groups` | List shared line groups | `listSharedLineGroups` |
| POST | `/phone/shared_line_groups` | Create a shared line group | `createASharedLineGroup` |
| GET | `/phone/shared_line_groups/{sharedLineGroupId}` | Get a shared line group | `getASharedLineGroup` |
| GET | `/phone/shared_line_groups/{sharedLineGroupId}/policies` | Get a shared line group policy | `getSharedLineGroupPolicy` |
| PATCH | `/phone/shared_line_groups/{sharedLineGroupId}/policies` | Update a shared line group policy | `updateSharedLineGroupPolicy` |
| DELETE | `/phone/shared_line_groups/{slgId}` | Delete a shared line group | `deleteASharedLineGroup` |
| PATCH | `/phone/shared_line_groups/{slgId}` | Update a shared line group | `updateASharedLineGroup` |
| DELETE | `/phone/shared_line_groups/{slgId}/members` | Unassign members from a shared line group | `deleteMembersOfSLG` |
| POST | `/phone/shared_line_groups/{slgId}/members` | Add members to a shared line group | `addMembersToSharedLineGroup` |
| DELETE | `/phone/shared_line_groups/{slgId}/members/{memberId}` | Unassign a member from a shared line group | `deleteAMemberSLG` |
| DELETE | `/phone/shared_line_groups/{slgId}/phone_numbers` | Unassign all phone numbers | `deletePhoneNumbersSLG` |
| POST | `/phone/shared_line_groups/{slgId}/phone_numbers` | Assign phone numbers | `assignPhoneNumbersSLG` |
| DELETE | `/phone/shared_line_groups/{slgId}/phone_numbers/{phoneNumberId}` | Unassign a phone number | `deleteAPhoneNumberSLG` |
| DELETE | `/phone/shared_line_groups/{slgId}/policies/{policyType}` | Delete an SLG policy setting | `removeSLGPolicySubSetting` |
| PATCH | `/phone/shared_line_groups/{slgId}/policies/{policyType}` | Update an SLG policy setting | `updateSLGPolicySubSetting` |
| POST | `/phone/shared_line_groups/{slgId}/policies/{policyType}` | Add a policy setting to a shared line group | `addSLGPolicySubSetting` |
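
The paths above use two placeholder names, `{sharedLineGroupId}` and `{slgId}`. A minimal sketch of a template expander that accepts one argument for both, assuming the two names identify the same shared line group ID; `expand_path` and `PARAM_ALIASES` are hypothetical names.

```python
import re
from urllib.parse import quote

# Assumption: slgId and sharedLineGroupId refer to the same identifier.
PARAM_ALIASES = {"slgId": "sharedLineGroupId"}


def expand_path(template, **params):
    """Hypothetical helper: fill {placeholders} with percent-encoded values."""

    def substitute(match):
        name = match.group(1)
        key = PARAM_ALIASES.get(name, name)
        # A missing parameter raises KeyError instead of emitting a bad path.
        return quote(str(params[key]), safe="")

    return re.sub(r"\{(\w+)\}", substitute, template)


member_path = expand_path(
    "/phone/shared_line_groups/{slgId}/members/{memberId}",
    sharedLineGroupId="group-1",  # hypothetical IDs
    memberId="member-7",
)
```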

### Sites

| Method | Endpoint | Summary | Operation ID |
|--------|----------|---------|-------------|
| GET | `/phone/sites` | List phone sites | `listPhoneSites` |
| POST | `/phone/sites` | Create a phone site | `createPhoneSite` |
| DELETE | `/phone/sites/{siteId}` | Delete a phone site | `deletePhoneSite` |
| GET | `/phone/sites/{siteId}` | Get phone site details | `getASite` |
| PATCH | `/phone/sites/{siteId}` | Update phone site details | `updateSiteDetails` |
| DELETE | `/phone/sites/{siteId}/outbound_caller_id/customized_numbers` | Remove customized outbound caller ID phone numbers | `deleteSiteOutboundCallerNumbers` |
| GET | `/phone/sites/{siteId}/outbound_caller_id/customized_numbers` | List customized outbound caller ID phone numbers | `listSiteCustomizeOutboundCallerNumbers` |
| POST | `/phone/sites/{siteId}/outbound_caller_id/customized_numbers` | Add customized outbound caller ID phone numbers | `addSiteOutboundCallerNumbers` |
| DELETE | `/phone/sites/{siteId}/settings/{settingType}` | Delete a site setting | `deleteSiteSetting` |
| GET | `/phone/sites/{siteId}/settings/{settingType}` | Get a phone site setting | `getSiteSettingForType` |
| PATCH | `/phone/sites/{siteId}/settings/{settingType}` | Update a site setting | `updateSiteSetting` |
| POST | `/phone/sites/{siteId}/settings/{settingType}` | Add a site setting | `addSiteSetting` |
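
All four site setting operations share `/phone/sites/{siteId}/settings/{settingType}` and differ only by method. A minimal sketch of a request builder for them, assuming bearer-token auth and JSON bodies; the helper name and action labels are hypothetical, and valid `settingType` values and payload fields come from the API Hub operation page.

```python
import json
from urllib.parse import quote
from urllib.request import Request

BASE_URL = "https://api.zoom.us/v2"

# Hypothetical action labels mapped to the methods listed in the table.
SITE_SETTING_METHODS = {
    "get": "GET",  # getSiteSettingForType
    "add": "POST",  # addSiteSetting
    "update": "PATCH",  # updateSiteSetting
    "delete": "DELETE",  # deleteSiteSetting
}


def site_setting_request(action, site_id, setting_type, token, payload=None):
    """Hypothetical helper: build (but do not send) a site setting request."""
    path = f"/phone/sites/{quote(site_id, safe='')}/settings/{quote(setting_type, safe='')}"
    headers = {"Authorization": f"Bearer {token}"}
    data = None
    if payload is not None:
        # Assumption: write operations take a JSON body.
        headers["Content-Type"] = "application/json"
        data = json.dumps(payload).encode("utf-8")
    return Request(
        BASE_URL + path,
        data=data,
        headers=headers,
        method=SITE_SETTING_METHODS[action],
    )
```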

### SMS

| Method | Endpoint | Summary | Operation ID |
|--------|----------|---------|-------------|
| POST | `/phone/sms/messages` | Post SMS message | `postSmsMessage` |
| GET | `/phone/sms/sessions` | Get account's SMS sessions | `accountSmsSession` |
| GET | `/phone/sms/sessions/{sessionId}` | Get SMS session details | `smsSessionDetails` |
| GET | `/phone/sms/sessions/{sessionId}/messages/{messageId}` | Get SMS by message ID | `smsByMessageId` |
| GET | `/phone/sms/sessions/{sessionId}/sync` | Sync SMS by session ID | `smsSessionSync` |
| GET | `/phone/users/{userId}/sms/sessions` | Get user's SMS sessions | `userSmsSession` |
| GET | `/phone/users/{userId}/sms/sessions/sync` | List user's SMS sessions in descending order | `GetSmsSessions` |

### SMS Campaign

| Method | Endpoint | Summary | Operation ID |
|--------|----------|---------|-------------|
| GET | `/phone/sms_campaigns` | List SMS campaigns | `listAccountSMSCampaigns` |
| GET | `/phone/sms_campaigns/{smsCampaignId}` | Get an SMS campaign | `GetSMSCampaign` |
| POST | `/phone/sms_campaigns/{smsCampaignId}/phone_numbers` | Assign a phone number to an SMS campaign | `assignCampaignPhoneNumbers` |
| GET | `/phone/sms_campaigns/{smsCampaignId}/phone_numbers/opt_status` | List opt statuses of phone numbers assigned to an SMS campaign | `getNumberCampaignOptStatus` |
| PATCH | `/phone/sms_campaigns/{smsCampaignId}/phone_numbers/opt_status` | Update opt statuses of phone numbers assigned to an SMS campaign | `updateNumberCampaignOptStatus` |
| DELETE | `/phone/sms_campaigns/{smsCampaignId}/phone_numbers/{phoneNumberId}` | Unassign a phone number | `unassignCampaignPhoneNumber` |
| GET | `/phone/user/{userId}/sms_campaigns/phone_numbers/opt_status` | List user's opt statuses of phone numbers | `getUserNumberCampaignOptStatus` |

### SMS Consent

| Method | Endpoint | Summary | Operation ID |
|--------|----------|---------|-------------|
| GET | `/phone/sms_consent/{consentId}/phone_numbers/opt_status` | List opt statuses of phone numbers assigned to SMS consent | `getNumberConsentOptStatus` |
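
Opt status can be read by campaign, by user, or by SMS consent policy. The user-scoped path is listed with the singular `/phone/user/` segment, unlike most user-scoped paths in this file, which use `/phone/users/`. A minimal sketch that keeps the three templates in one place; the scope labels and helper name are hypothetical, and any required query parameters are omitted.

```python
from urllib.parse import quote

BASE_URL = "https://api.zoom.us/v2"

# Hypothetical scope labels; paths match the SMS Campaign and SMS Consent tables.
OPT_STATUS_PATHS = {
    "campaign": "/phone/sms_campaigns/{id}/phone_numbers/opt_status",
    # Singular "user" is how this path appears in the inventory.
    "user": "/phone/user/{id}/sms_campaigns/phone_numbers/opt_status",
    "consent": "/phone/sms_consent/{id}/phone_numbers/opt_status",
}


def opt_status_url(scope, resource_id):
    """Hypothetical helper: return the GET URL for the given opt status scope."""
    return BASE_URL + OPT_STATUS_PATHS[scope].format(id=quote(resource_id, safe=""))
```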

### Users

| Method | Endpoint | Summary | Operation ID |
|--------|----------|---------|-------------|
| GET | `/phone/users` | List phone users | `listPhoneUsers` |
| POST | `/phone/users/batch` | Batch add users | `batchAddUsers` |
| PUT | `/phone/users/batch` | Update multiple users' properties in batch | `updateUsersPropertiesInBatch` |
| GET | `/phone/users/{userId}` | Get a user's profile | `phoneUser` |
| PATCH | `/phone/users/{userId}` | Update a user's profile | `updateUserProfile` |
| POST | `/phone/users/{userId}/calling_plans` | Assign calling plan to a user | `assignCallingPlan` |
| PUT | `/phone/users/{userId}/calling_plans` | Update user's calling plan | `updateCallingPlan` |
| DELETE | `/phone/users/{userId}/calling_plans/{planType}` | Unassign user's calling plan | `unassignCallingPlan` |
| DELETE | `/phone/users/{userId}/outbound_caller_id/customized_numbers` | Remove users' customized outbound caller ID phone numbers | `deleteUserOutboundCallerNumbers` |
| GET | `/phone/users/{userId}/outbound_caller_id/customized_numbers` | List users' phone numbers for a customized outbound caller ID | `listUserCustomizeOutboundCallerNumbers` |
| POST | `/phone/users/{userId}/outbound_caller_id/customized_numbers` | Add phone numbers for users' customized outbound caller ID | `addUserOutboundCallerNumbers` |
| GET | `/phone/users/{userId}/policies/{policyType}` | Get user policy details | `GetUserPolicyDetails` |
| PATCH | `/phone/users/{userId}/policies/{policyType}` | Update user policy | `updateUserPolicy` |
| GET | `/phone/users/{userId}/settings` | Get a user's profile settings | `phoneUserSettings` |
| PATCH | `/phone/users/{userId}/settings` | Update a user's profile settings | `updateUserSettings` |
| DELETE | `/phone/users/{userId}/settings/{settingType}` | Delete a user's shared access setting | `deleteUserSetting` |
| PATCH | `/phone/users/{userId}/settings/{settingType}` | Update a user's shared access setting | `updateUserSetting` |
| POST | `/phone/users/{userId}/settings/{settingType}` | Add a user's shared access setting | `addUserSetting` |
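
Unassigning a calling plan names the plan in the path (`{planType}`), while the assign path has no plan segment. A minimal sketch of both requests, with the assign body passed in by the caller; the helper names are hypothetical.

```python
import json
from urllib.parse import quote
from urllib.request import Request

BASE_URL = "https://api.zoom.us/v2"


def _plans_url(user_id):
    return f"{BASE_URL}/phone/users/{quote(user_id, safe='')}/calling_plans"


def assign_calling_plan_request(token, user_id, body):
    """Hypothetical helper for assignCallingPlan (POST)."""
    # The caller builds body from the operation schema.
    return Request(
        _plans_url(user_id),
        data=json.dumps(body).encode("utf-8"),
        headers={
            "Authorization": f"Bearer {token}",
            "Content-Type": "application/json",
        },
        method="POST",
    )


def unassign_calling_plan_request(token, user_id, plan_type):
    """Hypothetical helper for unassignCallingPlan (DELETE, plan type in the path)."""
    return Request(
        f"{_plans_url(user_id)}/{quote(str(plan_type), safe='')}",
        headers={"Authorization": f"Bearer {token}"},
        method="DELETE",
    )
```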

### Voicemails

| Method | Endpoint | Summary | Operation ID |
|--------|----------|---------|-------------|
| GET | `/phone/users/{userId}/call_logs/{id}/voice_mail` | Get user voicemail details from a call log | `getVoicemailDetailsByCallIdOrCallLogId` |
| GET | `/phone/users/{userId}/voice_mails` | Get user's voicemails | `phoneUserVoiceMails` |
| GET | `/phone/voice_mails` | Get account voicemails | `accountVoiceMails` |
| GET | `/phone/voice_mails/download/{fileId}` | Download a phone voicemail | `phoneDownloadVoicemailFile` |
| DELETE | `/phone/voice_mails/{voicemailId}` | Delete a voicemail | `deleteVoicemail` |
| GET | `/phone/voice_mails/{voicemailId}` | Get voicemail details | `getVoicemailDetails` |
| PATCH | `/phone/voice_mails/{voicemailId}` | Update voicemail read status | `updateVoicemailReadStatus` |

### Zoom Rooms

| Method | Endpoint | Summary | Operation ID |
|--------|----------|---------|-------------|
| GET | `/phone/rooms` | List Zoom Rooms under Zoom Phone license | `listZoomRooms` |
| POST | `/phone/rooms` | Add a Zoom Room to a Zoom Phone | `addZoomRoom` |
| GET | `/phone/rooms/unassigned` | List Zoom Rooms without Zoom Phone assignment | `listUnassignedZoomRooms` |
| DELETE | `/phone/rooms/{roomId}` | Remove a Zoom Room from a ZP account | `RemoveZoomRoom` |
| GET | `/phone/rooms/{roomId}` | Get a Zoom Room under Zoom Phone license | `getZoomRoom` |
| PATCH | `/phone/rooms/{roomId}` | Update a Zoom Room under Zoom Phone license | `updateZoomRoom` |
| POST | `/phone/rooms/{roomId}/calling_plans` | Assign calling plans to a Zoom Room | `assignCallingPlanToRoom` |
| DELETE | `/phone/rooms/{roomId}/calling_plans/{type}` | Remove a calling plan from a Zoom Room | `unassignCallingPlanFromRoom` |
| POST | `/phone/rooms/{roomId}/phone_numbers` | Assign phone numbers to a Zoom Room | `assignPhoneNumberToZoomRoom` |
| DELETE | `/phone/rooms/{roomId}/phone_numbers/{phoneNumberId}` | Remove a phone number from a Zoom Room | `UnassignPhoneNumberFromZoomRoom` |
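
`GET /phone/rooms/unassigned` also fits the `GET /phone/rooms/{roomId}` template, so tooling that maps a request path back to an operation ID (mocks, log analysis) should prefer literal segments, as OpenAPI does when it matches concrete paths before templated ones. A minimal sketch with hypothetical names:

```python
# GET routes from the Zoom Rooms table (hypothetical lookup structure).
ROOM_GET_ROUTES = {
    "/phone/rooms": "listZoomRooms",
    "/phone/rooms/unassigned": "listUnassignedZoomRooms",
    "/phone/rooms/{roomId}": "getZoomRoom",
}


def resolve_operation(path, routes=ROOM_GET_ROUTES):
    """Hypothetical helper: return the operation ID of the most literal match."""
    segments = path.strip("/").split("/")
    matches = []
    for template, operation_id in routes.items():
        parts = template.strip("/").split("/")
        if len(parts) != len(segments):
            continue
        if all(p.startswith("{") or p == s for p, s in zip(parts, segments)):
            placeholders = sum(p.startswith("{") for p in parts)
            matches.append((placeholders, operation_id))
    # The template with the fewest placeholders wins; None means no match.
    return min(matches)[1] if matches else None
```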
