# Zoom QSS API

Authoritative endpoint inventory for Quality of Service Subscription (QSS). This file mirrors the official Zoom API Hub OpenAPI document for this product area.

## Canonical Source

- OpenAPI JSON: https://developers.zoom.us/api-hub/qss/methods/endpoints.json
- Base URL: `https://api.zoom.us/v2`
- Authentication details: [authentication.md](authentication.md)

## Notes

- Endpoint methods and paths below are generated from the official Zoom API Hub `paths` object.
- Scopes are defined per operation and are often granular. Check the API Hub operation page for the exact scopes before implementing a call.
- Use this file for endpoint discovery and inventory. Use `../examples/` for orchestration patterns, not as the canonical source of path names.
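
To check this inventory against the canonical source, you can flatten the OpenAPI `paths` object into rows and recount them. This is a minimal sketch, not the generator used for this file. It assumes the JSON follows the standard OpenAPI layout (`paths`, then HTTP method, then `summary`, `operationId`, and `tags`). The function names are hypothetical.

```python
import json
import urllib.request

SPEC_URL = "https://developers.zoom.us/api-hub/qss/methods/endpoints.json"
HTTP_METHODS = {"get", "put", "post", "delete", "patch", "options", "head", "trace"}


def fetch_spec(url=SPEC_URL):
    """Hypothetical helper: download and parse the OpenAPI JSON."""
    with urllib.request.urlopen(url, timeout=30) as response:
        return json.load(response)


def list_operations(spec):
    """Hypothetical helper: return one row per (method, path) pair."""
    rows = []
    for path, item in spec.get("paths", {}).items():
        for method, operation in item.items():
            # Path items can also hold non-operation keys such as "parameters".
            if method not in HTTP_METHODS:
                continue
            # Assumption: standard OpenAPI operation fields.
            rows.append({
                "method": method.upper(),
                "path": path,
                "summary": operation.get("summary", ""),
                "operation_id": operation.get("operationId", ""),
                "tags": operation.get("tags", []),
            })
    return rows


def coverage(rows):
    """Hypothetical helper: count operations, distinct paths, and distinct tags."""
    return {
        "operations": len(rows),
        "paths": len({row["path"] for row in rows}),
        "tags": len({tag for row in rows for tag in row["tags"]}),
    }
```

Call `coverage(list_operations(fetch_spec()))` and compare the result with the Coverage table to detect drift.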

## Coverage

| Metric | Value |
|--------|-------|
| Endpoint operations | 3 |
| Path templates | 3 |
| Tags | 2 |

## Tag Index

| Tag | Operations |
|-----|------------|
| Dashboards | 2 |
| Video SDK Sessions | 1 |

## Endpoints by Tag

### Dashboards

| Method | Endpoint | Summary | Operation ID |
|--------|----------|---------|-------------|
| GET | `/metrics/meetings/{meetingId}/participants/qos_summary` | List meeting participants QoS Summary | `dashboardMeetingParticipantsQOSSummary` |
| GET | `/metrics/webinars/{webinarId}/participants/qos_summary` | List webinar participants QoS Summary | `dashboardWebinarParticipantsQOSSummary` |
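
The two Dashboards paths differ only in the resource segment and ID, so one helper can build either request. This is a minimal sketch with hypothetical function names. It assumes a bearer access token (see [authentication.md](authentication.md)) and that IDs starting with `/` or containing `//` need double URL encoding. Confirm both on the API Hub operation page.

```python
from urllib.parse import quote
from urllib.request import Request

BASE_URL = "https://api.zoom.us/v2"


def encode_id(resource_id):
    """Hypothetical helper: percent-encode an ID for use as one path segment."""
    raw = str(resource_id)
    encoded = quote(raw, safe="")
    # Assumption: IDs that start with "/" or contain "//" must be encoded twice.
    if raw.startswith("/") or "//" in raw:
        encoded = quote(encoded, safe="")
    return encoded


def participants_qos_request(kind, resource_id, access_token):
    """Hypothetical helper: build (but do not send) the GET request."""
    if kind not in ("meetings", "webinars"):
        raise ValueError("kind must be 'meetings' or 'webinars'")
    url = f"{BASE_URL}/metrics/{kind}/{encode_id(resource_id)}/participants/qos_summary"
    # Assumption: the token is sent as a bearer credential.
    return Request(url, headers={"Authorization": f"Bearer {access_token}"}, method="GET")
```

Pass the returned object to `urllib.request.urlopen` to send it.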

### Video SDK Sessions

| Method | Endpoint | Summary | Operation ID |
|--------|----------|---------|-------------|
| GET | `/videosdk/sessions/{sessionId}/users/qos_summary` | List session users QoS Summary | `sessionUsersQOSSummary` |
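
A list endpoint may return results across several pages. The sketch below walks those pages for one session, assuming token-based pagination through a `next_page_token` field and query parameter, and a bearer access token. None of these details come from this inventory, so verify them in the OpenAPI JSON. The function names are hypothetical.

```python
import json
from urllib.parse import quote, urlencode
from urllib.request import Request, urlopen

BASE_URL = "https://api.zoom.us/v2"


def fetch_json(url, access_token):
    """Hypothetical helper: send a GET request and parse the JSON body."""
    # Assumption: the token is sent as a bearer credential.
    request = Request(url, headers={"Authorization": f"Bearer {access_token}"})
    with urlopen(request, timeout=30) as response:
        return json.load(response)


def iter_session_users_qos(session_id, access_token, fetch=fetch_json):
    """Hypothetical helper: yield each page of the QoS summary response."""
    segment = quote(str(session_id), safe="")
    base = f"{BASE_URL}/videosdk/sessions/{segment}/users/qos_summary"
    page_token = ""
    while True:
        # Assumption: later pages are requested with "next_page_token".
        query = f"?{urlencode({'next_page_token': page_token})}" if page_token else ""
        page = fetch(base + query, access_token)
        yield page
        page_token = page.get("next_page_token", "")
        if not page_token:  # An empty or missing token marks the last page.
            return
```

The `fetch` parameter lets you substitute a stub in tests or a client that handles retries.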
