# Zoom Quality Management API

Authoritative endpoint inventory for Quality Management. This file mirrors the official Zoom API Hub OpenAPI document for this product area.

## Canonical Source

- OpenAPI JSON: https://developers.zoom.us/api-hub/quality-management/methods/endpoints.json
- Base URL: `https://api.zoom.us/v2`
- Authentication details: [authentication.md](authentication.md)

## Notes

- Endpoint methods and paths below are generated from the official Zoom API Hub `paths` object.
- Scopes are defined per operation and often use granular names. Check the API Hub operation page for the exact scopes before implementing a call.
- Use this file for endpoint discovery and inventory. Use `../examples/` for orchestration patterns, not as the canonical source of path names.
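
To check this inventory against the canonical source, the `paths` object can be flattened into table rows. This is a minimal sketch, assuming `endpoints.json` follows the standard OpenAPI layout (path, then lowercase HTTP method, then `tags`, `summary`, and `operationId`). The helpers `fetch_spec` and `list_operations` and the `sample` document are hypothetical, and this is not necessarily the generator used for this file.

```python
import json
from urllib.request import urlopen

SPEC_URL = "https://developers.zoom.us/api-hub/quality-management/methods/endpoints.json"

# Keys of an OpenAPI path item that describe operations.
HTTP_METHODS = {"get", "put", "post", "delete", "options", "head", "patch", "trace"}


def fetch_spec(url=SPEC_URL):
    """Hypothetical helper: download and parse the OpenAPI JSON."""
    with urlopen(url, timeout=30) as response:
        return json.load(response)


def list_operations(spec):
    """Hypothetical helper: return (tag, method, path, summary, operationId) rows."""
    rows = []
    for path, item in spec["paths"].items():
        for method, operation in item.items():
            # Skip non-operation keys such as "parameters".
            if method not in HTTP_METHODS:
                continue
            # Assumption: the first tag is the one used for grouping.
            tag = (operation.get("tags") or ["Untagged"])[0]
            rows.append((
                tag,
                method.upper(),
                path,
                operation.get("summary", ""),
                operation.get("operationId", ""),
            ))
    return rows


# Hypothetical offline sample in the assumed OpenAPI shape.
sample = {
    "paths": {
        "/qm/interactions": {
            "parameters": [],
            "get": {"tags": ["Interactions"], "summary": "List interactions",
                    "operationId": "ListInteractions"},
            "post": {"tags": ["Interactions"], "summary": "Add an interaction",
                     "operationId": "Addinteraction"},
        }
    }
}

for row in list_operations(sample):
    print(" | ".join(row))
```

Replace `sample` with `fetch_spec()` to compare the live document with the tables in this file.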

## Coverage

| Metric | Value |
|--------|-------|
| Endpoint operations | 6 |
| Path templates | 5 |
| Tags | 2 |

## Tag Index

| Tag | Operations |
|-----|------------|
| Evaluations | 3 |
| Interactions | 3 |
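
The operation count (6) exceeds the path template count (5) because `/qm/interactions` serves both GET and POST. The sketch below recomputes the Coverage and Tag Index values from the rows in Endpoints by Tag; the variable names are hypothetical.

```python
from collections import Counter

# (tag, method, path template) rows copied from the endpoint tables.
OPERATIONS = [
    ("Evaluations", "GET", "/qm/automated_evaluations"),
    ("Evaluations", "GET", "/qm/evaluation"),
    ("Evaluations", "GET", "/qm/evaluation/{evaluationId}"),
    ("Interactions", "GET", "/qm/interactions"),
    ("Interactions", "POST", "/qm/interactions"),
    ("Interactions", "GET", "/qm/interactions/{interactionId}"),
]

# Operations per tag, matching the Tag Index table.
per_tag = Counter(tag for tag, _, _ in OPERATIONS)

# A path shared by several methods counts once as a template.
coverage = {
    "operations": len(OPERATIONS),
    "path_templates": len({path for _, _, path in OPERATIONS}),
    "tags": len(per_tag),
}

print(coverage)       # {'operations': 6, 'path_templates': 5, 'tags': 2}
print(dict(per_tag))  # {'Evaluations': 3, 'Interactions': 3}
```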

## Endpoints by Tag

### Evaluations

| Method | Endpoint | Summary | Operation ID |
|--------|----------|---------|-------------|
| GET | `/qm/automated_evaluations` | List automated evaluations | `ListAutomatedEvaluations` |
| GET | `/qm/evaluation` | List evaluations | `Listevaluations` |
| GET | `/qm/evaluation/{evaluationId}` | View evaluation detail | `EvaluationDetail` |
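
All three evaluation operations are GET requests against the base URL. This is a minimal sketch of building them, assuming an OAuth access token sent as a `Bearer` header (see [authentication.md](authentication.md)). The function names, token, and evaluation ID are hypothetical, and query parameters are omitted because this file does not list them.

```python
from urllib.parse import quote
from urllib.request import Request

BASE_URL = "https://api.zoom.us/v2"


def build_get(path, token):
    """Hypothetical helper: build (but do not send) an authenticated GET."""
    # Assumption: the token is an OAuth access token with the required scopes.
    headers = {"Authorization": f"Bearer {token}"}
    return Request(BASE_URL + path, headers=headers, method="GET")


def list_automated_evaluations(token):
    return build_get("/qm/automated_evaluations", token)


def list_evaluations(token):
    # The path segment is singular: /qm/evaluation.
    return build_get("/qm/evaluation", token)


def evaluation_detail(evaluation_id, token):
    # Percent-encode the ID so characters such as "/" stay inside one segment.
    return build_get(f"/qm/evaluation/{quote(evaluation_id, safe='')}", token)


# Hypothetical placeholder values.
request = evaluation_detail("example-id", "ACCESS_TOKEN")
print(request.get_method(), request.full_url)
# GET https://api.zoom.us/v2/qm/evaluation/example-id
```

Pass the request to `urllib.request.urlopen` to send it, and check the API Hub operation page for the response schema.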

### Interactions

| Method | Endpoint | Summary | Operation ID |
|--------|----------|---------|-------------|
| GET | `/qm/interactions` | List interactions | `ListInteractions` |
| POST | `/qm/interactions` | Add an interaction | `Addinteraction` |
| GET | `/qm/interactions/{interactionId}` | View interaction detail | `InteractionDetail` |
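
`ListInteractions` and `Addinteraction` share one path, so the HTTP method alone selects the operation. The sketch below shows that split, assuming `Bearer` token authentication and a JSON request body for the POST. The function names are hypothetical, and `example_field` is a placeholder rather than a real field, since this file does not describe the body schema.

```python
import json
from urllib.parse import quote
from urllib.request import Request

BASE_URL = "https://api.zoom.us/v2"


def build_request(method, path, token, payload=None):
    """Hypothetical helper: build (but do not send) an authenticated request."""
    # Assumption: the token is an OAuth access token with the required scopes.
    headers = {"Authorization": f"Bearer {token}"}
    data = None
    if payload is not None:
        # Assumption: the request body is JSON.
        data = json.dumps(payload).encode("utf-8")
        headers["Content-Type"] = "application/json"
    return Request(BASE_URL + path, data=data, headers=headers, method=method)


def list_interactions(token):
    return build_request("GET", "/qm/interactions", token)


def add_interaction(payload, token):
    return build_request("POST", "/qm/interactions", token, payload)


def interaction_detail(interaction_id, token):
    # Percent-encode the ID so it stays inside one path segment.
    path = f"/qm/interactions/{quote(interaction_id, safe='')}"
    return build_request("GET", path, token)


# Hypothetical placeholder body; take the real fields from the API Hub page.
request = add_interaction({"example_field": "value"}, "ACCESS_TOKEN")
print(request.get_method(), request.full_url)
# POST https://api.zoom.us/v2/qm/interactions
```

Keeping request construction separate from sending makes the method, path, and body easy to verify offline.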
