# REST API - Rate Limits

Understanding and handling Zoom API rate limits for reliable integrations.

## Overview

Zoom APIs enforce rate limits to ensure fair usage. Limits vary by endpoint category and account type, and they are shared across all apps on an account.

## Rate Limit Categories

### Main REST API

| Category | Free | Pro | Business+ |
|----------|------|-----|-----------|
| **Light** | 4/sec, 6,000/day | 30/sec | 80/sec |
| **Medium** | 2/sec, 2,000/day | 20/sec | 60/sec |
| **Heavy** | 1/sec, 1,000/day | 10/sec* | 40/sec* |
| **Resource-Intensive** | 10/min, 30,000/day | 10/min* | 20/min* |

**\* Daily limits (shared):**
- **Pro**: 30,000/day (Heavy + Resource-Intensive combined)
- **Business+**: 60,000/day (Heavy + Resource-Intensive combined)
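
A per-second limit is easier to apply once it is converted into a gap between requests. A minimal sketch using the table values; the `minIntervalMs` helper and the 80% `share` default are assumptions for illustration, not part of the Zoom API.

```javascript
// Per-second limits copied from the Main REST API table
const PER_SECOND_LIMITS = {
  free: { light: 4, medium: 2, heavy: 1 },
  pro: { light: 30, medium: 20, heavy: 10 },
  business: { light: 80, medium: 60, heavy: 40 },  // Business+
};

// Hypothetical helper: smallest gap (ms) between requests that keeps one
// sender at or below `share` of the limit (0.8 is an assumed headroom value)
function minIntervalMs(tier, category, share = 0.8) {
  const perSecond = PER_SECOND_LIMITS[tier]?.[category];
  if (!perSecond) {
    throw new Error(`Unknown tier/category: ${tier}/${category}`);
  }
  return Math.ceil(1000 / (perSecond * share));
}

console.log(minIntervalMs('pro', 'medium'));  // 63
```

Pacing alone does not protect the daily quota: at the full Pro Heavy rate of 10/sec, 30,000 requests are used up in 3,000 seconds (50 minutes).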

### Zoom Phone API

| Category | Pro | Business+ |
|----------|-----|-----------|
| **Light** | 20/sec | 40/sec |
| **Medium** | 10/sec | 20/sec |
| **Heavy** | 5/sec, 15,000/day* | 10/sec, 30,000/day* |
| **Resource-Intensive** | 5/min, 15,000/day* | 10/min, 30,000/day* |

### Zoom Contact Center API

| Category | Pro | Business+ |
|----------|-----|-----------|
| **Light** | 20/sec | 40/sec |
| **Medium** | 10/sec | 20/sec |
| **Heavy** | 5/sec, 15,000/day* | 10/sec, 30,000/day* |

**\* Daily limit shared between Heavy and Resource-Intensive APIs** (applies to both the Zoom Phone and Zoom Contact Center tables)
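
A shared daily limit means both categories draw from one counter. A minimal sketch of client-side bookkeeping; `SharedDailyBudget` is a hypothetical class, and it assumes this process is the only consumer of the quota.

```javascript
// Hypothetical tracker: one counter for both categories that share the quota
class SharedDailyBudget {
  constructor(dailyLimit) {
    this.dailyLimit = dailyLimit;
    this.used = 0;
  }

  // Returns true if a request in this category fits in the remaining budget
  tryConsume(category) {
    const shared = ['heavy', 'resource-intensive'].includes(category.toLowerCase());
    if (!shared) return true;  // Light/Medium list no daily limit in these tables
    if (this.used >= this.dailyLimit) return false;
    this.used++;
    return true;
  }
}

const phonePro = new SharedDailyBudget(15000);  // Zoom Phone, Pro
for (let i = 0; i < 10000; i++) phonePro.tryConsume('Heavy');
for (let i = 0; i < 5000; i++) phonePro.tryConsume('Resource-Intensive');
console.log(phonePro.tryConsume('Heavy'));  // false
```

Other apps on the account consume the same quota, so treat a local counter as an estimate and create a fresh one each day.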

## Endpoint Category Examples

| Light | Medium | Heavy |
|-------|--------|-------|
| Add Meeting Registrant | Create Meeting | Get Daily Usage Report |
| Get A Meeting | Get Past Meeting Participants | List Devices |
| Get Meeting Recordings | List All Recordings | |
| Update A Meeting | List Meetings | |
| Delete Meeting Recordings | List Webinars | |

## Special Per-User Limits

### Meeting/Webinar Operations

| Operation | Limit | Reset |
|-----------|-------|-------|
| Meeting/Webinar Create/Update | **100/day per user** | 00:00 UTC |
| Registrant Addition | **3/day per registrant** | 00:00 UTC |
| Registrant Status Updates | **10/day per registrant** | 00:00 UTC |

**Note:** The 100/day limit is counted across all Meeting/Webinar IDs hosted by a given user, not per meeting or webinar.
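
These limits can be tracked locally by keying a counter on the user and the UTC date. A minimal in-memory sketch; `DailyUserCounter` and the host ID are hypothetical, and it assumes all create/update calls for a host pass through this one process.

```javascript
// Hypothetical per-user counter that resets at 00:00 UTC
class DailyUserCounter {
  constructor(limit) {
    this.limit = limit;
    this.counts = new Map();  // userId -> { day, count }
  }

  // Records one operation; returns false if today's limit is already reached
  tryRecord(userId, now = new Date()) {
    const day = now.toISOString().slice(0, 10);  // UTC date, YYYY-MM-DD
    const entry = this.counts.get(userId);
    const count = entry && entry.day === day ? entry.count : 0;
    if (count >= this.limit) return false;
    this.counts.set(userId, { day, count: count + 1 });
    return true;
  }
}

const meetingWrites = new DailyUserCounter(100);
const lateEvening = new Date('2025-01-19T23:59:00Z');
for (let i = 0; i < 100; i++) meetingWrites.tryRecord('host-a', lateEvening);

console.log(meetingWrites.tryRecord('host-a', lateEvening));  // false
console.log(meetingWrites.tryRecord('host-a', new Date('2025-01-20T00:00:00Z')));  // true
```

The same class covers the registrant limits when constructed with 3 or 10 and keyed by registrant.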

### Lock-Key Limits (Concurrent Operations)

Zoom enforces lock-key limits, which restrict concurrent operations on the same user resource:

| Scenario | Behavior |
|----------|----------|
| Multiple DELETE on same userId | Only 1 concurrent DELETE allowed |
| POST to `/v2/users` | Blocks GET/PATCH/PUT/DELETE until complete |

**Error Response:**
```json
{
  "code": 429,
  "message": "Too many concurrent requests. A request to disassociate this user has already been made."
}
```
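
One way to avoid this error is to serialize operations per user while leaving different users free to run in parallel. A minimal sketch using a promise chain per key; `withUserLock` is a hypothetical helper and assumes a single process.

```javascript
// userId -> promise that settles when the last queued task for that user ends
const tails = new Map();

// Hypothetical helper: runs `task` after all earlier tasks for the same user
function withUserLock(userId, task) {
  const previous = tails.get(userId) ?? Promise.resolve();
  const result = previous.then(() => task());

  // Swallow failures in the chain so one rejected task does not block the next
  const tail = result.catch(() => {});
  tails.set(userId, tail);

  // Drop the entry once no newer task has been queued for this user
  tail.then(() => {
    if (tails.get(userId) === tail) tails.delete(userId);
  });

  return result;  // The caller still sees the task's value or error
}

// The second task starts only after the first one finishes
withUserLock('user-1', async () => console.log('first operation'));
withUserLock('user-1', async () => console.log('second operation'));
```

Multiple processes or servers would need a shared lock (for example, in a database) instead of an in-memory map.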

## Response Headers

Every API response includes rate limit headers:

| Header | Description |
|--------|-------------|
| `X-RateLimit-Category` | Light, Medium, Heavy, or Resource-intensive |
| `X-RateLimit-Type` | `QPS` (per-second) or `Daily-limit` |
| `X-RateLimit-Limit` | Maximum requests in current window |
| `X-RateLimit-Remaining` | Requests remaining in current window |

### On Per-Second/Minute Limit Hit

| Header | Description |
|--------|-------------|
| `X-RateLimit-Reset` | Unix timestamp when limit resets |

### On Daily Limit Hit

| Header | Description |
|--------|-------------|
| `Retry-After` | ISO 8601 datetime after which you can retry |

### Example Headers

**Normal response:**
```
X-RateLimit-Category: Medium
X-RateLimit-Type: QPS
X-RateLimit-Limit: 60
X-RateLimit-Remaining: 55
```

**Rate limited (per-second):**
```
HTTP/1.1 429 Too Many Requests
X-RateLimit-Category: Light
X-RateLimit-Type: QPS
X-RateLimit-Limit: 80
X-RateLimit-Remaining: 0
X-RateLimit-Reset: 1705312800
```

**Rate limited (daily):**
```
HTTP/1.1 429 Too Many Requests
X-RateLimit-Category: Heavy
X-RateLimit-Type: Daily-limit
X-RateLimit-Limit: 60000
X-RateLimit-Remaining: 0
Retry-After: 2025-01-20T00:00:00Z
```
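
The two reset headers use different formats, so it helps to normalize them into one wait time. A minimal sketch; `waitMsFromHeaders` is a hypothetical helper, and it assumes `X-RateLimit-Reset` is in seconds (as the 10-digit example suggests) and that the global `Headers` class is available (browsers, Node.js 18+).

```javascript
// Hypothetical helper: milliseconds to wait, or null if no reset header exists
function waitMsFromHeaders(headers, nowMs = Date.now()) {
  // Daily limit: ISO 8601 datetime
  const retryAtMs = Date.parse(headers.get('Retry-After') ?? '');
  if (!Number.isNaN(retryAtMs)) {
    return Math.max(0, retryAtMs - nowMs);
  }

  // Per-second/minute limit: Unix timestamp, assumed to be in seconds
  const resetSec = Number.parseInt(headers.get('X-RateLimit-Reset') ?? '', 10);
  if (!Number.isNaN(resetSec)) {
    return Math.max(0, resetSec * 1000 - nowMs);
  }

  return null;
}

const limited = new Headers({ 'X-RateLimit-Reset': '1705312800' });
console.log(waitMsFromHeaders(limited, 1705312799500));  // 500
```

Clamping at zero handles a reset time that has already passed; a `null` result lets the caller fall back to backoff.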

## Error Responses

### Per-Second Limit

```json
{
  "code": 429,
  "message": "You have reached the maximum per-second rate limit for this API. Try again later."
}
```

### Daily Limit

```json
{
  "code": 429,
  "message": "You have reached the maximum daily rate limit for this API. Refer to the response header for details on when you can make another request."
}
```
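
All of these errors share code 429, but each calls for a different reaction. A minimal sketch of telling them apart; `classify429` and its return labels are hypothetical, and matching on message text assumes the wording shown on this page stays stable.

```javascript
// Hypothetical classifier: typeHeader is the X-RateLimit-Type value (or null)
function classify429(typeHeader, body) {
  const message = (body.message ?? '').toLowerCase();

  // Lock-key errors are identified here by message text only (assumption)
  if (message.includes('concurrent')) return 'concurrent';

  // Prefer the header when it is present
  if (typeHeader === 'Daily-limit') return 'daily';
  if (typeHeader === 'QPS') return 'per-second';

  // Fall back to the message text
  if (message.includes('daily')) return 'daily';
  if (message.includes('per-second')) return 'per-second';
  return 'unknown';
}

console.log(classify429('Daily-limit', { code: 429 }));  // daily
```

A `per-second` result suits a short backoff, `daily` suits rescheduling the job, and `concurrent` suits waiting for the in-flight operation on that user.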

## Handling Rate Limits

### Basic Retry with Backoff

```javascript
async function callZoomAPI(url, options, maxRetries = 5) {
  for (let attempt = 0; attempt < maxRetries; attempt++) {
    const response = await fetch(url, options);
    
    if (response.status === 429) {
      // Check for Retry-After (daily limit)
      const retryAfter = response.headers.get('Retry-After');
      if (retryAfter) {
        const retryDate = new Date(retryAfter);
        const waitMs = retryDate - Date.now();
        console.log(`Daily limit hit. Retry after: ${retryAfter}`);
        await sleep(waitMs);
        continue;
      }
      
      // Per-second limit - use exponential backoff
      const delay = Math.pow(2, attempt) * 1000;
      const jitter = delay * 0.2 * Math.random();  // 20% jitter
      console.log(`Rate limited. Retrying in ${delay + jitter}ms`);
      await sleep(delay + jitter);
      continue;
    }
    
    return response;
  }
  
  throw new Error('Max retries exceeded');
}
```
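
When choosing `maxRetries`, it helps to know how long the backoff path can block. The delays 1s, 2s, 4s, and so on form a geometric series, sketched here with a hypothetical `backoffRangeMs` helper that assumes every attempt returns a per-second 429 and ignores request latency.

```javascript
// Hypothetical helper: total time spent sleeping if every attempt is limited
function backoffRangeMs(maxRetries, baseMs = 1000, jitterFraction = 0.2) {
  // Sum of baseMs * 2^attempt for attempt = 0 .. maxRetries - 1
  const min = baseMs * (2 ** maxRetries - 1);
  // Jitter adds at most jitterFraction to each delay
  const max = Math.round(min * (1 + jitterFraction));
  return { min, max };
}

console.log(backoffRangeMs(5));  // { min: 31000, max: 37200 }
```

Each extra retry roughly doubles the worst-case wait, so keep the total below any timeout imposed by the caller.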

### Monitor Rate Limit Headers

```javascript
async function callAPIWithMonitoring(url, options) {
  const response = await fetch(url, options);
  
  const remaining = parseInt(response.headers.get('X-RateLimit-Remaining'));
  const limit = parseInt(response.headers.get('X-RateLimit-Limit'));
  const category = response.headers.get('X-RateLimit-Category');
  const type = response.headers.get('X-RateLimit-Type');
  
  console.log(`[${category}/${type}] ${remaining}/${limit} remaining`);
  
  // Proactive throttling
  if (remaining < limit * 0.1) {  // Less than 10% remaining
    console.warn('Approaching rate limit - throttling requests');
    await sleep(1000);  // Slow down
  }
  
  return response;
}
```

### Request Queue Pattern

For high-volume applications, queue requests to cap how many run concurrently:

```javascript
const sleep = (ms) => new Promise((resolve) => setTimeout(resolve, ms));

class RateLimitedQueue {
  constructor(maxConcurrent = 10, minDelayMs = 100) {
    this.queue = [];
    this.running = 0;
    this.maxConcurrent = maxConcurrent;
    this.minDelayMs = minDelayMs;
  }
  
  async add(requestFn) {
    return new Promise((resolve, reject) => {
      this.queue.push({ requestFn, resolve, reject });
      this.process();
    });
  }
  
  async process() {
    if (this.running >= this.maxConcurrent || this.queue.length === 0) {
      return;
    }
    
    const { requestFn, resolve, reject } = this.queue.shift();
    this.running++;
    
    try {
      const result = await requestFn();
      resolve(result);
    } catch (error) {
      reject(error);
    } finally {
      this.running--;
      await sleep(this.minDelayMs);
      this.process();
    }
  }
}

// Usage
const queue = new RateLimitedQueue(10, 100);  // 10 concurrent, 100ms min delay

const results = await Promise.all([
  queue.add(() => fetch('/api/users/1')),
  queue.add(() => fetch('/api/users/2')),
  queue.add(() => fetch('/api/users/3')),
  // ... more requests
]);
```
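
A concurrency cap does not directly enforce a requests-per-second limit, because throughput also depends on response time. A sliding-window limiter is a different technique that bounds request starts per window. A minimal single-process sketch; `SlidingWindowLimiter` is a hypothetical class.

```javascript
const sleep = (ms) => new Promise((resolve) => setTimeout(resolve, ms));

// Hypothetical limiter: schedules at most `limit` starts per `windowMs`
class SlidingWindowLimiter {
  constructor(limit, windowMs) {
    this.limit = limit;
    this.windowMs = windowMs;
    this.starts = [];  // Scheduled times of the most recent `limit` starts
  }

  // Reserves the next slot and returns how long to wait for it (ms)
  reserve(nowMs = Date.now()) {
    let startAt = nowMs;
    if (this.starts.length === this.limit) {
      // Wait until the oldest tracked start has left the window
      startAt = Math.max(nowMs, this.starts.shift() + this.windowMs);
    }
    this.starts.push(startAt);
    return startAt - nowMs;
  }

  async run(requestFn) {
    await sleep(this.reserve());
    return requestFn();
  }
}

const limiter = new SlidingWindowLimiter(2, 1000);  // 2/sec (Free, Medium)
console.log([0, 0, 0].map((now) => limiter.reserve(now)));  // [ 0, 0, 1000 ]
```

Use one limiter per category, and set it somewhat below the documented limit to absorb timer drift and traffic from other apps.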

## Best Practices

### 1. Cache GET Responses

```javascript
const cache = new Map();
const CACHE_TTL = 60000;  // 1 minute

async function cachedGet(url, options) {
  const cached = cache.get(url);
  if (cached && Date.now() - cached.timestamp < CACHE_TTL) {
    return cached.data;
  }
  
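  const response = await fetch(url, options);
  if (!response.ok) {
    // Never cache error bodies (such as a 429) as if they were data
    throw new Error(`Request failed with status ${response.status}`);
  }
  const data = await response.json();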
  
  cache.set(url, { data, timestamp: Date.now() });
  return data;
}
```

### 2. Use Webhooks Instead of Polling

Instead of polling for changes:
```javascript
// DON'T: Poll every minute
setInterval(async () => {
  const meetings = await getMeetings();  // Uses API quota: 1,440 calls per day
}, 60000);
```

Use webhooks:
```javascript
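import express from 'express';  // Assumes an Express server

const app = express();
app.use(express.json());  // Required to populate req.body

// DO: Receive webhook events
app.post('/webhook', (req, res) => {
  const event = req.body;
  if (event.event === 'meeting.started') {
    handleMeetingStarted(event.payload);  // Your own handler
  }
  res.status(200).send();
});

app.listen(3000);  // Example port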
```

### 3. Batch Operations

Use list endpoints with pagination instead of individual fetches:
```javascript
// DON'T: Fetch users one by one
for (const userId of userIds) {
  const user = await getUser(userId);  // N API calls
}

// DO: Fetch users in batches
const users = await listUsers({ page_size: 300 });  // 1 API call per page of up to 300 users
```
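
Accounts with more users than one page holds need a pagination loop. A minimal sketch, assuming the response has a `users` array and a `next_page_token` that is empty on the last page; `listAllUsers` and the injected `fetchPage` function are hypothetical.

```javascript
// Hypothetical helper: follows page tokens until none is returned
async function listAllUsers(fetchPage, pageSize = 300) {
  const users = [];
  let token = '';
  do {
    // Assumed response shape: { users: [...], next_page_token: string }
    const page = await fetchPage({ page_size: pageSize, next_page_token: token });
    users.push(...page.users);
    token = page.next_page_token;
  } while (token);
  return users;
}

// Stand-in for the real HTTP call, keyed by page token
const fakePages = {
  '': { users: ['a', 'b'], next_page_token: 'p2' },
  p2: { users: ['c'], next_page_token: '' },
};

listAllUsers(async (query) => fakePages[query.next_page_token], 2)
  .then((users) => console.log(users));  // [ 'a', 'b', 'c' ]
```

At 300 users per page, 1,000 users cost 4 calls instead of 1,000.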

### 4. Use QSS for Quality Data

For Quality of Service data, use the push-based Quality of Service Subscription (QSS) instead of polling:
- Streams telemetry via webhooks or WebSocket
- Pushes data 4-6 times per minute
- Reduces the need to poll the Reports API

### 5. Distribute Requests Over Time

```javascript
const sleep = (ms) => new Promise((resolve) => setTimeout(resolve, ms));

// DON'T: Burst all requests at once
await Promise.all(users.map(u => updateUser(u)));  // May hit rate limit

// DO: Distribute over time
for (const user of users) {
  await updateUser(user);
  await sleep(100);  // 100ms between requests
}
```

## Account Type Notes

### Rate Limits Are Per-Account

- Limits are shared by ALL users and ALL apps on the account
- Upgrading the account increases limits for everyone on it
- Limits are not per-app, so one heavy app can exhaust the quota for the others
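
If you control several apps on one account, one option is to divide the account limit among them and configure each app with its portion. A minimal sketch; `allocateLimit`, the app names, and the weights are hypothetical, and the split is enforced by your apps, not by Zoom.

```javascript
// Hypothetical helper: splits an account-wide limit in proportion to weights
function allocateLimit(accountLimit, weights) {
  const total = Object.values(weights).reduce((sum, w) => sum + w, 0);
  return Object.fromEntries(
    Object.entries(weights).map(([app, weight]) => [
      app,
      // Round down so the portions never add up to more than the limit
      Math.floor((accountLimit * weight) / total),
    ])
  );
}

// Business+ Medium limit (60/sec) split across three example apps
console.log(allocateLimit(60, { sync: 3, reports: 2, dashboard: 1 }));
// { sync: 30, reports: 20, dashboard: 10 }
```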

### Business+ Includes

- Business
- Education
- Enterprise
- Partners

### Video SDK Accounts

| Plan | Uses Limits |
|------|-------------|
| Pay As You Go (Deprecated) | Pro |
| Annual Prepay Monthly Usage | Pro |
| All other plans | Business+ |
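
The account and plan rules in this section can be collapsed into one lookup that selects which limit column applies. A minimal sketch; `limitTier` is a hypothetical helper, and the strings are the labels used on this page, not identifiers returned by the Zoom API.

```javascript
// Labels taken from this page (assumed to be supplied by your own config)
const BUSINESS_PLUS = new Set(['Business', 'Education', 'Enterprise', 'Partners']);
const VIDEO_SDK_PRO = new Set(['Pay As You Go', 'Annual Prepay Monthly Usage']);

// Hypothetical helper: returns 'Free', 'Pro', or 'Business+'
function limitTier(plan, isVideoSdk = false) {
  if (isVideoSdk) {
    return VIDEO_SDK_PRO.has(plan) ? 'Pro' : 'Business+';
  }
  if (BUSINESS_PLUS.has(plan)) return 'Business+';
  if (plan === 'Free' || plan === 'Pro') return plan;
  throw new Error(`Unknown plan: ${plan}`);
}

console.log(limitTier('Education'));  // Business+
console.log(limitTier('Annual Prepay Monthly Usage', true));  // Pro
```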

## Event Subscription Limits

- **Maximum 10 event subscriptions** per application
- **No limit** on events per subscription
- Event subscription API has **Heavy** rate limit
- WebSocket: Only 1 subscription connection at a time (new connection closes previous)
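
Because a new WebSocket connection closes the previous one, callers within a process should share a single connection. A minimal sketch; `createSingleConnection` and the injected `connect` function are hypothetical, and the actual WebSocket setup is left out.

```javascript
// Hypothetical wrapper: every caller of get() shares one connection attempt
function createSingleConnection(connect) {
  let pending = null;
  return {
    get() {
      pending ??= Promise.resolve()
        .then(() => connect())
        .catch((error) => {
          pending = null;  // Allow a retry after a failed attempt
          throw error;
        });
      return pending;
    },
    // Call from the socket's close handler so the next get() reconnects
    reset() {
      pending = null;
    },
  };
}

// Stand-in for opening a real socket
let opened = 0;
const connection = createSingleConnection(async () => ({ id: ++opened }));
Promise.all([connection.get(), connection.get()])
  .then(() => console.log(opened));  // 1
```

With several server instances, only one of them should hold the connection; otherwise they will keep disconnecting each other.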

## Common Gotchas

| Issue | Cause / Solution |
|-------|------------------|
| 429 on your first request of the day | Another app on the account used the shared quota |
| Limits differ from those documented | Check the account type (Free/Pro/Business+) |
| Meeting creation fails at 100/day | Per-user limit - use a different host or wait for the 00:00 UTC reset |
| Concurrent DELETE errors | Serialize DELETE operations on the same user |
| Daily limit hit unexpectedly | Heavy and Resource-Intensive APIs share one daily quota |

## Resources

- **Rate limits docs**: https://developers.zoom.us/docs/api/rest/rate-limits/
- **QSS docs**: https://developers.zoom.us/docs/api/rest/qss-api/
- **Webhooks docs**: https://developers.zoom.us/docs/api/rest/webhook-reference/
