# REST API - Recordings

Cloud recording management endpoints.

## Overview

List, download, and delete Zoom cloud recordings. Endpoint paths are relative to the API base URL, `https://api.zoom.us/v2`.

## Endpoints

### List User Recordings

```http
GET /users/{userId}/recordings
```

Query parameters:
- `from` - Start date (YYYY-MM-DD)
- `to` - End date (YYYY-MM-DD)
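
A minimal sketch of this request with `curl`. The helper name `list_user_recordings` and the variables `ZOOM_API_BASE` and `ZOOM_ACCESS_TOKEN` are hypothetical. It assumes the base URL `https://api.zoom.us/v2` and an OAuth access token sent as a Bearer header.

```bash
# Assumption: base URL and Bearer-token auth; variable names are hypothetical.
ZOOM_API_BASE="${ZOOM_API_BASE:-https://api.zoom.us/v2}"

# Hypothetical helper: print a user's recordings (JSON) for a date range.
list_user_recordings() {
  local user_id="$1" from="$2" to="$3" day
  # Check the YYYY-MM-DD shape of both dates before calling the API.
  for day in "$from" "$to"; do
    case "$day" in
      [0-9][0-9][0-9][0-9]-[0-9][0-9]-[0-9][0-9]) ;;
      *) echo "invalid date (expected YYYY-MM-DD): $day" >&2; return 2 ;;
    esac
  done
  # --fail turns HTTP 4xx/5xx responses into a non-zero exit status.
  curl -sS --fail \
    -H "Authorization: Bearer ${ZOOM_ACCESS_TOKEN:?set ZOOM_ACCESS_TOKEN}" \
    "${ZOOM_API_BASE}/users/${user_id}/recordings?from=${from}&to=${to}"
}
```

Example call: `list_user_recordings "$USER_ID" 2024-01-01 2024-01-31`. The sketch fetches a single page and does not check how wide the date range is; see the API Reference for current pagination and range limits.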

### Get Meeting Recordings

```http
GET /meetings/{meetingId}/recordings
```
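
A sketch of building this path safely. It assumes `{meetingId}` may be a numeric ID or a base64-style meeting UUID, and that a UUID starting with `/` or containing `//` must be URL-encoded twice; confirm both against the API Reference. The helper names, `ZOOM_API_BASE`, `ZOOM_ACCESS_TOKEN`, the base URL, and Bearer-token auth are also assumptions.

```bash
# Assumption: base URL and Bearer-token auth; variable names are hypothetical.
ZOOM_API_BASE="${ZOOM_API_BASE:-https://api.zoom.us/v2}"

# Hypothetical helper: percent-encode only %, +, / and =.
# % is handled first so the escapes added afterwards are left intact.
encode_once() {
  printf '%s\n' "$1" |
    sed -e 's/%/%25/g' -e 's/+/%2B/g' -e 's|/|%2F|g' -e 's/=/%3D/g'
}

# Assumption: a leading "/" or an embedded "//" requires double encoding.
encode_meeting_id() {
  case "$1" in
    /*|*//*) encode_once "$(encode_once "$1")" ;;
    *) encode_once "$1" ;;
  esac
}

# Hypothetical helper: print the recordings (JSON) for one meeting.
get_meeting_recordings() {
  curl -sS --fail \
    -H "Authorization: Bearer ${ZOOM_ACCESS_TOKEN:?set ZOOM_ACCESS_TOKEN}" \
    "${ZOOM_API_BASE}/meetings/$(encode_meeting_id "$1")/recordings"
}
```

Numeric IDs pass through unchanged, so the same helper covers both forms. `encode_once` is not a general-purpose URL encoder.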

### Delete Recordings

Deletes all recording files for the meeting.

```http
DELETE /meetings/{meetingId}/recordings
```
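
A minimal sketch of a cautious delete. It assumes the endpoint accepts an `action` query parameter, where `trash` moves files to the trash and `delete` removes them permanently; verify this against the API Reference. The helper name, `ZOOM_API_BASE`, `ZOOM_ACCESS_TOKEN`, the base URL, and Bearer-token auth are also assumptions.

```bash
# Assumption: base URL and Bearer-token auth; variable names are hypothetical.
ZOOM_API_BASE="${ZOOM_API_BASE:-https://api.zoom.us/v2}"

# Hypothetical helper. Expects a meeting ID that is already URL-safe.
delete_meeting_recordings() {
  # Assumption: action=trash|delete. Default to the recoverable option.
  local meeting_id="$1" action="${2:-trash}"
  case "$action" in
    trash|delete) ;;
    *) echo "action must be trash or delete" >&2; return 2 ;;
  esac
  curl -sS --fail -X DELETE \
    -H "Authorization: Bearer ${ZOOM_ACCESS_TOKEN:?set ZOOM_ACCESS_TOKEN}" \
    "${ZOOM_API_BASE}/meetings/${meeting_id}/recordings?action=${action}"
}
```

Defaulting to `trash` makes permanent deletion an explicit choice: `delete_meeting_recordings "$MEETING_ID" delete`.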

### Delete Single Recording File

```http
DELETE /meetings/{meetingId}/recordings/{recordingId}
```
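
This endpoint removes one file per request, so removing several files takes a loop. A sketch, assuming each `{recordingId}` is a file ID taken from the meeting's recordings response. The helper name, `ZOOM_API_BASE`, `ZOOM_ACCESS_TOKEN`, the base URL, and Bearer-token auth are also assumptions.

```bash
# Assumption: base URL and Bearer-token auth; variable names are hypothetical.
ZOOM_API_BASE="${ZOOM_API_BASE:-https://api.zoom.us/v2}"

# Hypothetical helper: delete_recording_files MEETING_ID RECORDING_ID...
# Expects IDs that are already URL-safe.
delete_recording_files() {
  local meeting_id="$1" recording_id
  shift
  for recording_id in "$@"; do
    # Stop at the first failed request instead of continuing blindly.
    curl -sS --fail -X DELETE \
      -H "Authorization: Bearer ${ZOOM_ACCESS_TOKEN:?set ZOOM_ACCESS_TOKEN}" \
      "${ZOOM_API_BASE}/meetings/${meeting_id}/recordings/${recording_id}" ||
      return 1
  done
}
```

Example call: `delete_recording_files "$MEETING_ID" "$FILE_ID_1" "$FILE_ID_2"`.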

## Recording Files

Response includes multiple file types:

| Type | Description |
|------|-------------|
| `shared_screen_with_speaker_view` | Screen share + speaker |
| `shared_screen_with_gallery_view` | Screen share + gallery |
| `active_speaker` | Speaker view only |
| `gallery_view` | Gallery view only |
| `audio_only` | Audio file (M4A) |
| `chat_file` | Chat transcript |
| `timeline` | Meeting timeline |
| `audio_transcript` | VTT transcript |
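
When saving files locally, the type can drive the file extension. A sketch: M4A and VTT come from the table, while MP4 for the video views, TXT for chat, JSON for the timeline, and the `bin` fallback are assumptions. The helper name `extension_for_type` is hypothetical.

```bash
# Hypothetical helper: map a recording type to a local file extension.
extension_for_type() {
  case "$1" in
    # Assumption: the video views are delivered as MP4.
    shared_screen_with_speaker_view|shared_screen_with_gallery_view|active_speaker|gallery_view)
      echo mp4 ;;
    audio_only)       echo m4a ;;
    chat_file)        echo txt ;;   # assumption: plain text
    timeline)         echo json ;;  # assumption: JSON
    audio_transcript) echo vtt ;;
    *)                echo bin ;;   # fallback for types not listed in the table
  esac
}
```

If the response reports a file extension directly, prefer that value over a local mapping.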

## Download Recordings

```bash
# Get download URL from recording files
GET {download_url}?access_token={token}
```

**Note:** Download URLs require authentication with an access token that has permission to read recordings (see Required Scopes).
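
A token in the query string can end up in logs that record URLs. This sketch swaps in an `Authorization` header instead, assuming the download URL accepts a Bearer token and may redirect to the file. The helper name `download_recording` and the variable `ZOOM_ACCESS_TOKEN` are hypothetical.

```bash
# Hypothetical helper: download_recording DOWNLOAD_URL DEST_PATH
download_recording() {
  local url="$1" dest="$2"
  # Assumption: the URL accepts a Bearer header. -L follows redirects.
  # Write to a temporary name so a failed transfer never appears complete.
  if curl -sS --fail -L \
      -H "Authorization: Bearer ${ZOOM_ACCESS_TOKEN:?set ZOOM_ACCESS_TOKEN}" \
      -o "${dest}.part" "$url"; then
    mv "${dest}.part" "$dest"
  else
    rm -f "${dest}.part"
    return 1
  fi
}
```

Example call: `download_recording "$DOWNLOAD_URL" meeting.m4a`. Without `--fail`, `curl` would save an HTTP error response body as if it were the recording.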

## Required Scopes

- `recording:read` - View/download recordings
- `recording:write` - Delete recordings

## Resources

- **API Reference**: https://developers.zoom.us/docs/api/rest/reference/zoom-api/methods/#tag/Cloud-Recording
