# REST API - Reports

Endpoints for usage reports and analytics.

## Overview

Use these endpoints to retrieve daily usage totals, meeting details, meeting and webinar participant lists, and active/inactive host reports.

## Endpoints

### Daily Usage Report

```bash
GET /report/daily
```

Query parameters:
- `year` - Year to report on (required)
- `month` - Month to report on (required)
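
A minimal sketch of calling this endpoint with both query parameters. It assumes the base URL `https://api.zoom.us/v2`, an OAuth access token in `ZOOM_ACCESS_TOKEN`, and a numeric month. The function name is hypothetical.

```bash
# Hypothetical helper: fetch the daily usage report for one month.
# Assumptions: base URL https://api.zoom.us/v2, bearer token in ZOOM_ACCESS_TOKEN.
fetch_daily_usage() {
  year="$1"
  month="$2"
  # --get sends the --data-urlencode values as query parameters.
  curl --fail --silent --show-error --get \
    -H "Authorization: Bearer ${ZOOM_ACCESS_TOKEN:?token not set}" \
    --data-urlencode "year=$year" \
    --data-urlencode "month=$month" \
    "https://api.zoom.us/v2/report/daily"
}
```

For example, `fetch_daily_usage 2024 1` requests the report for January 2024.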

### Meeting Participants Report

```bash
GET /report/meetings/{meetingId}/participants
```
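
A large meeting may not fit in one response, so the sketch below requests pages until none remain. It assumes the endpoint paginates with `page_size` and `next_page_token` (neither is listed on this page), the base URL `https://api.zoom.us/v2`, and a token in `ZOOM_ACCESS_TOKEN`. The function name is hypothetical.

```bash
# Hypothetical helper: print every page of a meeting's participants report.
# Assumptions: page_size/next_page_token pagination, base URL https://api.zoom.us/v2,
# bearer token in ZOOM_ACCESS_TOKEN.
fetch_meeting_participants() {
  meeting_id="$1"
  token=""
  while :; do
    # next_page_token is only sent once a previous page has returned one.
    page=$(curl --fail --silent --show-error --get \
      -H "Authorization: Bearer ${ZOOM_ACCESS_TOKEN:?token not set}" \
      --data-urlencode "page_size=30" \
      ${token:+--data-urlencode "next_page_token=$token"} \
      "https://api.zoom.us/v2/report/meetings/$meeting_id/participants") || return 1
    printf '%s\n' "$page"

    # Extract the token; an empty or missing value marks the last page.
    token=$(printf '%s' "$page" |
      sed -n 's/.*"next_page_token": *"\([^"]*\)".*/\1/p')
    [ -n "$token" ] || break
  done
}
```

`sed` keeps the sketch free of extra dependencies; a JSON parser such as `jq` is a sturdier choice for production scripts.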

### Meeting Details Report

```bash
GET /report/meetings/{meetingId}
```
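
A minimal sketch showing how `{meetingId}` is substituted into the path. It assumes a numeric meeting ID (so no URL encoding is needed), the base URL `https://api.zoom.us/v2`, and a token in `ZOOM_ACCESS_TOKEN`. The function name is hypothetical.

```bash
# Hypothetical helper: fetch the details report for one meeting.
# Assumptions: numeric meeting ID, base URL https://api.zoom.us/v2,
# bearer token in ZOOM_ACCESS_TOKEN.
fetch_meeting_details() {
  meeting_id="$1"
  # --fail turns HTTP error responses into a non-zero exit status.
  curl --fail --silent --show-error \
    -H "Authorization: Bearer ${ZOOM_ACCESS_TOKEN:?token not set}" \
    "https://api.zoom.us/v2/report/meetings/$meeting_id"
}
```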

### Webinar Participants Report

```bash
GET /report/webinars/{webinarId}/participants
```
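
One way to keep a copy of this report is to write the response to a file named after the webinar. This sketch assumes a numeric webinar ID, the base URL `https://api.zoom.us/v2`, and a token in `ZOOM_ACCESS_TOKEN`. It makes a single request, so if the results are paginated only the first page is saved. The function and file names are hypothetical.

```bash
# Hypothetical helper: save one response of a webinar's participants report.
# Assumptions: numeric webinar ID, base URL https://api.zoom.us/v2,
# bearer token in ZOOM_ACCESS_TOKEN.
save_webinar_participants() {
  webinar_id="$1"
  # --output writes the response body to a file (hypothetical name) instead of stdout.
  curl --fail --silent --show-error \
    -H "Authorization: Bearer ${ZOOM_ACCESS_TOKEN:?token not set}" \
    --output "webinar-$webinar_id-participants.json" \
    "https://api.zoom.us/v2/report/webinars/$webinar_id/participants"
}
```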

### Active/Inactive Host Report

```bash
GET /report/users
```
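
A minimal sketch of selecting active or inactive hosts over a date range. The query parameters `type`, `from`, and `to` (dates as `YYYY-MM-DD`) are assumptions not listed on this page, so confirm them against the API reference. It also assumes the base URL `https://api.zoom.us/v2` and a token in `ZOOM_ACCESS_TOKEN`. The function name is hypothetical.

```bash
# Hypothetical helper: fetch the active or inactive host report.
# Assumptions: type/from/to query parameters, base URL https://api.zoom.us/v2,
# bearer token in ZOOM_ACCESS_TOKEN.
fetch_host_report() {
  host_type="$1"
  from_date="$2"
  to_date="$3"
  # Reject anything other than the two report types before calling the API.
  case "$host_type" in
    active|inactive) ;;
    *) echo "type must be active or inactive" >&2; return 2 ;;
  esac
  curl --fail --silent --show-error --get \
    -H "Authorization: Bearer ${ZOOM_ACCESS_TOKEN:?token not set}" \
    --data-urlencode "type=$host_type" \
    --data-urlencode "from=$from_date" \
    --data-urlencode "to=$to_date" \
    "https://api.zoom.us/v2/report/users"
}
```

For example, `fetch_host_report inactive 2024-01-01 2024-01-31` requests inactive hosts for January 2024.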

## Response Data

### Daily Usage

```json
{
  "dates": [
    {
      "date": "2024-01-15",
      "new_users": 5,
      "meetings": 25,
      "participants": 150,
      "meeting_minutes": 3600
    }
  ]
}
```
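
Each entry in `dates` covers one day, so a monthly total is the sum of a field across all entries. The sketch below assumes the field appears only inside `dates` and holds a non-negative integer. The function name and the second day of sample data are hypothetical.

```bash
# Hypothetical helper: sum a numeric field across the JSON read from stdin.
# Assumption: the field appears only inside "dates" and is a non-negative integer.
sum_daily_field() {
  # grep -o emits one line per match; awk adds the value after the colon.
  grep -o "\"$1\": *[0-9]*" | awk -F: '{ total += $2 } END { print total + 0 }'
}

# The 2024-01-16 entry is made-up data for illustration.
report='{"dates":[{"date":"2024-01-15","meetings":25},{"date":"2024-01-16","meetings":10}]}'
printf '%s\n' "$report" | sum_daily_field meetings  # prints 35
```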

### Meeting Participants

```json
{
  "participants": [
    {
      "id": "user_id",
      "name": "User Name",
      "user_email": "user@example.com",
      "join_time": "2024-01-15T10:00:00Z",
      "leave_time": "2024-01-15T11:00:00Z",
      "duration": 3600
    }
  ]
}
```
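
In this sample, `join_time` and `leave_time` are one hour apart and `duration` is 3600, which suggests `duration` is measured in seconds. A quick check, assuming GNU `date` (its `-d` option differs on BSD and macOS); the function name is hypothetical.

```bash
# Hypothetical helper: seconds elapsed between two ISO 8601 timestamps.
# Assumption: GNU date, which parses timestamps passed with -d.
seconds_between() {
  start=$(date -u -d "$1" +%s)
  end=$(date -u -d "$2" +%s)
  echo $((end - start))
}

seconds_between "2024-01-15T10:00:00Z" "2024-01-15T11:00:00Z"  # prints 3600
```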

## Required Scopes

- `report:read` - View reports

## Resources

- **API Reference**: https://developers.zoom.us/docs/api/rest/reference/zoom-api/methods/#tag/Reports
