# Zoom Revenue Accelerator API

Authoritative endpoint inventory for Revenue Accelerator. This file mirrors the official Zoom API Hub OpenAPI document for this product area.

## Canonical Source

- OpenAPI JSON: https://developers.zoom.us/api-hub/iq/methods/endpoints.json
- Base URL: `https://api.zoom.us/v2`
- Authentication details: [authentication.md](authentication.md)
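
A full request URL is the base URL plus a path template with its `{placeholders}` filled in. The sketch below shows one way to build such a request without sending it. `build_request` and the sample IDs are hypothetical, and the Bearer header assumes an OAuth access token obtained as described in [authentication.md](authentication.md).

```python
from urllib.parse import quote
from urllib.request import Request

BASE_URL = "https://api.zoom.us/v2"


def build_request(method: str, path_template: str, token: str, **path_params: str) -> Request:
    """Hypothetical helper: build (but do not send) a request for one endpoint row."""
    # Percent-encode each value so it stays inside a single path segment.
    encoded = {name: quote(value, safe="") for name, value in path_params.items()}
    url = BASE_URL + path_template.format(**encoded)
    # Assumption: the access token is sent as a Bearer token.
    return Request(url, method=method, headers={"Authorization": f"Bearer {token}"})


# "ACCESS_TOKEN" and "deal/1" are placeholders, not real values.
req = build_request("GET", "/zra/deals/{dealId}", "ACCESS_TOKEN", dealId="deal/1")
print(req.get_method(), req.full_url)
# GET https://api.zoom.us/v2/zra/deals/deal%2F1
```

Passing the result to `urllib.request.urlopen` would send it.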

## Notes

- Endpoint methods and paths below are generated from the official Zoom API Hub `paths` object.
- Scopes are defined per operation and often use granular names. Check the API Hub operation page for the exact scopes before implementing a call.
- Use this file for endpoint discovery and inventory. Use `../examples/` for orchestration patterns, not as the canonical source of path names.
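
A minimal sketch of how table rows can be derived from an OpenAPI `paths` object, useful for checking this file against a fresh download of the JSON. It is not the generator that produced this file: `inventory_rows` is hypothetical, and `sample_spec` is a hand-written fragment built from the CRM rows.

```python
from collections.abc import Iterator
from typing import Any

# Path item keys that OpenAPI 3.x treats as operations.
HTTP_METHODS = {"get", "put", "post", "delete", "options", "head", "patch", "trace"}


def inventory_rows(spec: dict[str, Any]) -> Iterator[str]:
    """Hypothetical helper: yield one markdown table row per operation."""
    for path, item in sorted(spec["paths"].items()):
        for method, op in sorted(item.items()):
            if method not in HTTP_METHODS:
                continue  # Skip non-operation keys such as "parameters".
            summary = op.get("summary", "")
            operation_id = op.get("operationId", "")
            yield f"| {method.upper()} | `{path}` | {summary} | `{operation_id}` |"


# Hand-written fragment for illustration; not a copy of the official document.
sample_spec = {
    "paths": {
        "/zra/crm/settings": {
            "parameters": [],
            "post": {"summary": "Register CRM API connection", "operationId": "registerCrm"},
            "get": {"summary": "Get current CRM API registration", "operationId": "getCrmRegistration"},
        }
    }
}

rows = list(inventory_rows(sample_spec))
print("\n".join(rows))
```

The sketch copies `operationId` values verbatim, so irregular spellings in the spec carry through unchanged.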

## Coverage

| Metric | Value |
|--------|-------|
| Endpoint operations | 75 |
| Path templates | 51 |
| Tags | 6 |

## Tag Index

| Tag | Operations |
|-----|------------|
| Accounts | 2 |
| Conversations | 34 |
| CRM | 12 |
| Deals | 8 |
| ScheduleMeetings | 1 |
| Teams | 18 |
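
Operations (75) outnumber path templates (51) because one path can carry several HTTP methods, and the per-tag counts sum to the operation total (2 + 34 + 12 + 8 + 1 + 18 = 75). The sketch below shows one way to recompute these metrics, assuming each operation lists its tag in the standard OpenAPI `tags` array. `coverage` and the sample fragment are hypothetical.

```python
from collections import Counter
from typing import Any

HTTP_METHODS = {"get", "put", "post", "delete", "options", "head", "patch", "trace"}


def coverage(spec: dict[str, Any]) -> dict[str, Any]:
    """Hypothetical helper: count operations, path templates, and operations per tag."""
    per_tag: Counter[str] = Counter()
    operations = 0
    for item in spec["paths"].values():
        for method, op in item.items():
            if method in HTTP_METHODS:
                operations += 1
                # Assumption: tags come from the operation's "tags" array.
                per_tag.update(op.get("tags", []))
    return {
        "operations": operations,
        "path_templates": len(spec["paths"]),
        "tags": len(per_tag),
        "per_tag": dict(per_tag),
    }


# Hand-written fragment: two paths, three operations, two tags.
fragment = {
    "paths": {
        "/zra/crm/deals": {"get": {"tags": ["CRM"]}, "post": {"tags": ["CRM"]}},
        "/zra/scheduled": {"get": {"tags": ["ScheduleMeetings"]}},
    }
}

metrics = coverage(fragment)
print(metrics["operations"], metrics["path_templates"], metrics["tags"])
# 3 2 2
```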

## Endpoints by Tag

### Accounts

| Method | Endpoint | Summary | Operation ID |
|--------|----------|---------|-------------|
| GET | `/iq/settings/indicators` | Get indicators settings [Deprecated] | `accountSettingsIndicatorsDeprecated` |
| GET | `/zra/settings/indicators` | Get indicators settings | `accountIndicatorsSettings` |
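
Every deprecated `/iq/` path in this inventory has a `/zra/` path with the same suffix and method, as this pair shows. A minimal migration sketch can therefore swap the prefix. `to_zra_path` is a hypothetical helper, and it assumes nothing about payloads or scopes, which may differ between the two versions and should be checked on each operation page.

```python
DEPRECATED_PREFIX = "/iq/"
CURRENT_PREFIX = "/zra/"


def to_zra_path(path: str) -> str:
    """Hypothetical helper: map a deprecated /iq/ path to its /zra/ counterpart."""
    if path.startswith(DEPRECATED_PREFIX):
        # Only the path changes here; payload and scope parity are not assumed.
        return CURRENT_PREFIX + path[len(DEPRECATED_PREFIX):]
    return path  # Paths without the deprecated prefix pass through unchanged.


print(to_zra_path("/iq/settings/indicators"))
# /zra/settings/indicators
```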

### Conversations

| Method | Endpoint | Summary | Operation ID |
|--------|----------|---------|-------------|
| GET | `/iq/conversations` | List conversations [Deprecated] | `listConversationsDeprecated` |
| POST | `/iq/conversations` | Add conversation by file ID or download URL [Deprecated] | `AddConversationByFileIdOrDownloadUrlDeprecated` |
| DELETE | `/iq/conversations/{conversationId}` | Delete conversation by conversation ID [Deprecated] | `deleteConversationDeprecated` |
| GET | `/iq/conversations/{conversationId}` | Get conversation information [Deprecated] | `getConversationInfoDeprecated` |
| GET | `/iq/conversations/{conversationId}/comments` | Get conversation comments [Deprecated] | `getConversationCommentsDeprecated` |
| POST | `/iq/conversations/{conversationId}/comments` | Add new comments to the conversation [Deprecated] | `addConversationCommentDeprecated` |
| DELETE | `/iq/conversations/{conversationId}/comments/{commentId}` | Delete conversation's comment [Deprecated] | `deleteConversationCommentDeprecated` |
| PATCH | `/iq/conversations/{conversationId}/comments/{commentId}` | Edit conversation comment [Deprecated] | `editConversationCommentDeprecated` |
| GET | `/iq/conversations/{conversationId}/content_analysis` | Get conversation content analysis [Deprecated] | `getConversationContentAnalysisDeprecated` |
| GET | `/iq/conversations/{conversationId}/interactions` | Get conversation interactions [Deprecated] | `getConversationInteractionsDeprecated` |
| GET | `/iq/conversations/{conversationId}/scorecards` | Get conversation scorecards [Deprecated] | `getConversationScorecardsDeprecated` |
| PATCH | `/iq/conversations/{conversationId}/update_host` | Update conversation host ID to a new host ID by conversation ID [Deprecated] | `UpdateconversationhostidtonewhostidbyconversationidDeprecated` |
| POST | `/iq/files` | Upload IQ file [Deprecated] | `UploadIQFileDeprecated` |
| POST | `/iq/files/multipart` | Upload iq multipart file. [Deprecated] | `UploadIqMultipartFileDeprecated` |
| POST | `/iq/files/multipart/upload_events` | Initiate and complete a multipart upload. [Deprecated] | `InitiateAndCompleteAMultipartUpload. [Deprecated]` |
| POST | `/iq/users/{userId}/conversations` | Add conversation by meeting record url or meeting UUID. [Deprecated] | `addConversationDeprecated` |
| GET | `/iq/users/{userId}/conversations/playlists` | Get a user's playlist [Deprecated] | `getUserPlaylistDeprecated` |
| GET | `/zra/conversations` | List conversations | `listAllConversations` |
| POST | `/zra/conversations` | Add conversation by file ID or download URL | `AddConversationByFileIdOrDownloadUrl` |
| DELETE | `/zra/conversations/{conversationId}` | Delete conversation by conversation ID | `deleteConversationById` |
| GET | `/zra/conversations/{conversationId}` | Get conversation information | `getConversationDetail` |
| GET | `/zra/conversations/{conversationId}/comments` | Get conversation comments | `getConversationCommentsById` |
| POST | `/zra/conversations/{conversationId}/comments` | Add new comments to the conversation | `addConversationComments` |
| DELETE | `/zra/conversations/{conversationId}/comments/{commentId}` | Delete conversation's comment | `deleteConversationCommentById` |
| PATCH | `/zra/conversations/{conversationId}/comments/{commentId}` | Edit conversation comment | `editConversationCommentById` |
| GET | `/zra/conversations/{conversationId}/content_analysis` | Get conversation content analysis | `getConversationContentAnalysisById` |
| GET | `/zra/conversations/{conversationId}/interactions` | Get conversation interactions | `getConversationInteraction` |
| GET | `/zra/conversations/{conversationId}/scorecards` | Get conversation scorecards | `getConversationScorecardsById` |
| PATCH | `/zra/conversations/{conversationId}/update_host` | Update conversation host ID | `UpdateConversationhostid2NewHostidByConversationId` |
| POST | `/zra/files` | Upload IQ file | `UploadZraFile` |
| POST | `/zra/files/multipart` | Upload iq multipart file. | `UploadZraMultipartFile.` |
| POST | `/zra/files/multipart/upload_events` | Initiate and complete a multipart upload. | `InitiateAndCompleteAMultipartUpload` |
| POST | `/zra/users/{userId}/conversations` | Add conversation by meeting record url or meeting UUID. | `addConversationByRecord` |
| GET | `/zra/users/{userId}/conversations/playlists` | Get a user's playlist | `getUserPlaylists` |
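
A conversation's details, comments, content analysis, interactions, and scorecards each have their own `GET` endpoint. The sketch below gathers them into one dictionary. The paths come from the table; `fetch_conversation_bundle` and the `get_json` callable (any authenticated client that returns parsed JSON for a path) are hypothetical, and no response fields are assumed.

```python
from collections.abc import Callable
from typing import Any
from urllib.parse import quote

# GET sub-resources listed under /zra/conversations/{conversationId}.
SUBRESOURCES = ("comments", "content_analysis", "interactions", "scorecards")


def fetch_conversation_bundle(get_json: Callable[[str], Any], conversation_id: str) -> dict[str, Any]:
    """Hypothetical helper: fetch a conversation and its read-only views."""
    base = f"/zra/conversations/{quote(conversation_id, safe='')}"
    bundle = {"detail": get_json(base)}
    for name in SUBRESOURCES:
        # One request per sub-resource; pagination is not handled here.
        bundle[name] = get_json(f"{base}/{name}")
    return bundle


# Stub client that echoes the path instead of calling Zoom; "conv-1" is a placeholder ID.
bundle = fetch_conversation_bundle(lambda path: {"requested": path}, "conv-1")
print(bundle["scorecards"])
# {'requested': '/zra/conversations/conv-1/scorecards'}
```

Injecting the client keeps authentication and retry logic out of the path handling.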

### CRM

| Method | Endpoint | Summary | Operation ID |
|--------|----------|---------|-------------|
| GET | `/zra/crm/accounts` | Get CRM accounts | `getCrmAccounts` |
| POST | `/zra/crm/accounts` | Bulk import CRM accounts | `bulkImportAccounts` |
| GET | `/zra/crm/contacts` | Get CRM contacts | `getCrmContacts` |
| POST | `/zra/crm/contacts` | Bulk import CRM contacts | `bulkImportContacts` |
| GET | `/zra/crm/deals` | Get CRM deals | `getCrmDeals` |
| POST | `/zra/crm/deals` | Bulk import CRM deals | `bulkImportDeals` |
| GET | `/zra/crm/leads` | Get CRM leads | `getCrmLeads` |
| POST | `/zra/crm/leads` | Bulk import CRM leads | `bulkImportLeads` |
| DELETE | `/zra/crm/settings` | Unregister CRM API connection | `unregisterCrm` |
| GET | `/zra/crm/settings` | Get current CRM API registration | `getCrmRegistration` |
| POST | `/zra/crm/settings` | Register CRM API connection | `registerCrm` |
| GET | `/zra/crm/tasks/{taskId}` | Poll async task result | `getAsyncTask` |

### Deals

| Method | Endpoint | Summary | Operation ID |
|--------|----------|---------|-------------|
| GET | `/iq/deals` | List deals [Deprecated] | `listDealsDeprecated` |
| GET | `/iq/deals/{dealId}` | Get deal information [Deprecated] | `getDealInfoDeprecated` |
| DELETE | `/iq/deals/{dealId}/activities` | Delete activity from the deal [Deprecated] | `DeleteActivityFromTheDealDeprecated` |
| GET | `/iq/deals/{dealId}/activities` | Get deal activities [Deprecated] | `getDealActivitiesDeprecated` |
| GET | `/zra/deals` | List deals | `listAllDeals` |
| GET | `/zra/deals/{dealId}` | Get deal information | `getDealDetail` |
| DELETE | `/zra/deals/{dealId}/activities` | Delete activity from the deal | `DeleteActivityFromDeal` |
| GET | `/zra/deals/{dealId}/activities` | Get deal activities | `geAllActivitiesFromDeal` |

### ScheduleMeetings

| Method | Endpoint | Summary | Operation ID |
|--------|----------|---------|-------------|
| GET | `/zra/scheduled` | List scheduled meetings | `Listallscheduledmeetings` |

### Teams

| Method | Endpoint | Summary | Operation ID |
|--------|----------|---------|-------------|
| GET | `/iq/teams` | List account teams [Deprecated] | `ListAccountTeamsDeprecated` |
| POST | `/zra/team` | Create team | `CreateTeam` |
| GET | `/zra/team/unassigned_team_users` | List unassigned team users | `ListUnassignedTeamUsers` |
| DELETE | `/zra/team/{teamId}` | Delete team | `DeleteTeam` |
| GET | `/zra/team/{teamId}` | Get team detail | `GetTeamDetail` |
| PATCH | `/zra/team/{teamId}` | Update team name | `UpdateTeam` |
| DELETE | `/zra/team/{teamId}/access/granted-from` | Remove additional access from current team | `DeleteSharedFromTeams` |
| POST | `/zra/team/{teamId}/access/granted-from` | Grant additional access to current team | `AddSharedFromTeams` |
| DELETE | `/zra/team/{teamId}/access/granted-to` | Remove additional access from target teams | `DeleteSharedToTeams` |
| POST | `/zra/team/{teamId}/access/granted-to` | Grant additional access to target teams | `AddSharedToTeams` |
| PATCH | `/zra/team/{teamId}/parent_team` | Move team to new parent | `MoveTeam` |
| DELETE | `/zra/team/{teamId}/team_managers` | Unassign team managers | `UnassignTeamManagers` |
| GET | `/zra/team/{teamId}/team_managers` | List team managers | `ListTeamManagers` |
| POST | `/zra/team/{teamId}/team_managers` | Assign team managers | `AssignTeamManagers` |
| DELETE | `/zra/team/{teamId}/team_members` | Unassign team members | `UnassignTeamMembers` |
| GET | `/zra/team/{teamId}/team_members` | List team members | `ListTeamMembers` |
| POST | `/zra/team/{teamId}/team_members` | Assign team members | `AssignTeamMembers` |
| GET | `/zra/teams` | List account teams | `ListTeams` |
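
Team membership has separate list (`GET`), assign (`POST`), and unassign (`DELETE`) operations on one path, so syncing a team to a desired roster can be treated as a set difference. The sketch below plans those calls without sending them. `plan_member_sync` and the sample IDs are hypothetical, and how user IDs are serialized into each request is left to the operation pages.

```python
from urllib.parse import quote


def plan_member_sync(
    team_id: str, current: set[str], desired: set[str]
) -> list[tuple[str, str, list[str]]]:
    """Hypothetical helper: return (method, path, user IDs) calls needed to reach `desired`."""
    path = f"/zra/team/{quote(team_id, safe='')}/team_members"
    to_assign = sorted(desired - current)
    to_unassign = sorted(current - desired)

    plan = []
    if to_assign:
        plan.append(("POST", path, to_assign))  # AssignTeamMembers
    if to_unassign:
        plan.append(("DELETE", path, to_unassign))  # UnassignTeamMembers
    return plan


# Assumption: `current` was collected from ListTeamMembers; all IDs are placeholders.
plan = plan_member_sync("team-1", current={"u1", "u2"}, desired={"u2", "u3"})
for step in plan:
    print(step)
```

The `team_managers` path exposes the same three methods, so the same planning logic could apply there.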
