# Zoom Rooms API

Authoritative endpoint inventory for the Rooms product area, which covers Zoom Rooms, Workspaces, and Visitor Management. This file mirrors the official Zoom API Hub OpenAPI document for that area.

## Canonical Source

- OpenAPI JSON: https://developers.zoom.us/api-hub/rooms/methods/endpoints.json
- Base URL: `https://api.zoom.us/v2`
- Authentication details: [authentication.md](authentication.md)
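
Every path in this file is relative to the base URL. The minimal sketch here joins the two into a request, assuming an OAuth bearer token is already available (see [authentication.md](authentication.md) for the actual flow). The helper name `build_request` and the token value are hypothetical.

```python
import urllib.request

BASE_URL = "https://api.zoom.us/v2"


def build_request(method: str, path: str, access_token: str) -> urllib.request.Request:
    """Hypothetical helper: join the base URL with an endpoint path."""
    return urllib.request.Request(
        BASE_URL + path,
        method=method,
        # Assumption: the access token is sent as an OAuth bearer token.
        headers={"Authorization": f"Bearer {access_token}"},
    )


# listZoomRooms: the request is built but not sent.
# Passing it to urllib.request.urlopen() would send it.
list_rooms = build_request("GET", "/rooms", "YOUR_ACCESS_TOKEN")
```

File upload operations may need a different host or content type, so confirm those on the API Hub operation page.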

## Notes

- Endpoint methods and paths below are generated from the official Zoom API Hub `paths` object.
- Scopes are defined per operation and are frequently granular. Check the API Hub operation page for the exact scope names before implementing a call.
- Use this file for endpoint discovery and inventory. Use `../examples/` for orchestration patterns, not as the canonical source of path names.
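
The notes above can be sketched as a walk over the `paths` object that yields one row per operation. The function name is a hypothetical placeholder.

```python
HTTP_METHODS = {"get", "put", "post", "delete", "patch"}


def list_operations(spec: dict) -> list:
    """Hypothetical helper: one (method, path, operationId) row per operation."""
    rows = []
    for path, item in spec["paths"].items():
        for method, op in item.items():
            # Path items can also hold non-operation keys such as "parameters".
            if method not in HTTP_METHODS:
                continue
            rows.append((method.upper(), path, op.get("operationId")))
    return rows


# Tiny stand-in for endpoints.json.
sample = {"paths": {"/rooms": {
    "parameters": [],
    "get": {"operationId": "listZoomRooms"},
    "post": {"operationId": "addARoom"},
}}}
rows = list_operations(sample)
```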

## Coverage

| Metric | Value |
|--------|-------|
| Endpoint operations | 121 |
| Path templates | 70 |
| Tags | 10 |
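
Operations outnumber path templates because one path can accept several HTTP methods. A rough way to recompute these three metrics from an OpenAPI document is sketched here, assuming the standard `paths` and `tags` layout. The `coverage` helper is hypothetical, and the sample reproduces only the Visitor Management paths.

```python
HTTP_METHODS = {"get", "put", "post", "delete", "patch"}


def coverage(spec: dict) -> dict:
    """Hypothetical helper: count operations, path templates, and distinct tags."""
    ops = [
        op
        for item in spec["paths"].values()
        for method, op in item.items()
        if method in HTTP_METHODS  # one operation per method and path pair
    ]
    # Assumption: tags are stored in each operation's standard "tags" list.
    tags = {tag for op in ops for tag in op.get("tags", [])}
    return {"operations": len(ops), "paths": len(spec["paths"]), "tags": len(tags)}


visitor = {"tags": ["Visitor Management"]}
sample = {"paths": {
    "/visitor/invitation": {"get": visitor, "post": visitor},
    "/visitor/invitation/{invitationId}": {"delete": visitor, "get": visitor, "patch": visitor},
    "/visitor/invitation/{invitationId}/checkin": {"post": visitor},
}}
stats = coverage(sample)  # {'operations': 6, 'paths': 3, 'tags': 1}
```

Running the same function on a downloaded `endpoints.json` is one way to notice when this inventory has drifted from the source.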

## Tag Index

| Tag | Operations |
|-----|------------|
| Room Apps | 1 |
| Visitor Management | 6 |
| Workspaces | 33 |
| Zoom Rooms | 20 |
| Zoom Rooms Account | 4 |
| Zoom Rooms Calendar | 7 |
| Zoom Rooms Content | 31 |
| Zoom Rooms Devices | 2 |
| Zoom Rooms Location | 10 |
| Zoom Rooms Tags | 7 |
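
As a quick consistency check, assuming each operation carries exactly one tag, the per-tag counts should add up to the total number of endpoint operations:

$$
1 + 6 + 33 + 20 + 4 + 7 + 31 + 2 + 10 + 7 = 121
$$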

## Endpoints by Tag

### Room Apps

| Method | Endpoint | Summary | Operation ID |
|--------|----------|---------|-------------|
| POST | `/rooms/controller/apps/config` | Config Zoom Room Controller Apps | `ConfigZoomRoomControllerApps` |

### Visitor Management

| Method | Endpoint | Summary | Operation ID |
|--------|----------|---------|-------------|
| GET | `/visitor/invitation` | Get a list of visitors by location | `invitationList` |
| POST | `/visitor/invitation` | Send an invitation | `createInvitation` |
| DELETE | `/visitor/invitation/{invitationId}` | Delete an Invitation | `deleteInvitation` |
| GET | `/visitor/invitation/{invitationId}` | Invitation details by invitationID | `getInvitation` |
| PATCH | `/visitor/invitation/{invitationId}` | Update an invitation | `updateInvitation` |
| POST | `/visitor/invitation/{invitationId}/checkin` | Check in a visitor | `checkinVisitor` |
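
Segments in braces, such as `{invitationId}`, are placeholders to fill in before calling an endpoint. This small sketch substitutes them and percent-encodes each value so that reserved characters cannot change the path. The `expand_path` helper and the ID value are hypothetical.

```python
import re
from urllib.parse import quote


def expand_path(template: str, **params: str) -> str:
    """Hypothetical helper: fill {name} placeholders in a path template."""
    def substitute(match: re.Match) -> str:
        # A missing parameter raises KeyError instead of leaving braces in the URL.
        # safe="" also encodes "/", keeping each value inside a single segment.
        return quote(str(params[match.group(1)]), safe="")

    return re.sub(r"\{(\w+)\}", substitute, template)


# checkinVisitor with a made-up invitation ID.
checkin = expand_path("/visitor/invitation/{invitationId}/checkin", invitationId="abc/1")
# "/visitor/invitation/abc%2F1/checkin"
```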

### Workspaces

| Method | Endpoint | Summary | Operation ID |
|--------|----------|---------|-------------|
| GET | `/workspaces` | List workspaces | `listWorkspaces` |
| POST | `/workspaces` | Create a workspace | `createWorkspace` |
| GET | `/workspaces/additional_informations` | List workspace additional information with time range | `Getaworkspaceadditionalenhancements` |
| GET | `/workspaces/assets` | Get all workspace assets | `Getallworkspaceassets` |
| POST | `/workspaces/assets` | Create a workspace asset | `AddaWorkspaceasset` |
| DELETE | `/workspaces/assets/{assetId}` | Delete a workspace asset | `DeleteaWorkspaceasset` |
| GET | `/workspaces/assets/{assetId}` | Get a workspace asset | `get_workspace_asset` |
| PATCH | `/workspaces/assets/{assetId}` | Edit a workspace asset | `PatchWorkspaceasset` |
| POST | `/workspaces/events` | Check in/out of a reservation | `reservationEvent` |
| POST | `/workspaces/floormap/files` | Add or update a workspace floor map | `AddOrUpdateAWorkspaceFloorMap` |
| GET | `/workspaces/locations/{locationId}/floor_map` | Get a workspace location floor map | `Getlocationfloormap` |
| GET | `/workspaces/released_workspaces_by_timeout` | List released workspaces by timeout | `getWorksapceReservationReleaseInof` |
| PATCH | `/workspaces/settings` | Update workspace settings | `updateWorkspaceSettings` |
| DELETE | `/workspaces/settings/photos` | Delete workspace photos | `DeleteaWorkspacephoto` |
| POST | `/workspaces/settings/photos` | Add a workspace photo | `AddaWorkspacephoto` |
| GET | `/workspaces/usage` | Get a location's hot desk usage | `getHotDeskUsage` |
| GET | `/workspaces/users/{userId}/calendar/settings` | Get workspace calendar free/busy event | `GetWorkspaceCalendarFree/BusyEvent` |
| POST | `/workspaces/users/{userId}/calendar/settings` | Set workspace calendar free/busy event | `SetCalendarFree/BusyEvent` |
| GET | `/workspaces/users/{userId}/reservations` | Get a user's workspace reservations | `userListReservations` |
| DELETE | `/workspaces/{locationId}/background` | Delete a workspace floor map | `DeleteWorkspaceFloorMap` |
| DELETE | `/workspaces/{workspaceId}` | Delete a workspace | `deleteWorkspace` |
| GET | `/workspaces/{workspaceId}` | Get a workspace | `getWorkspace` |
| PATCH | `/workspaces/{workspaceId}` | Update a workspace | `updateWorkspace` |
| DELETE | `/workspaces/{workspaceId}/assignment` | Delete a desk assignment | `Deleteadeskassignment` |
| GET | `/workspaces/{workspaceId}/assignment` | Get a desk assignment | `Getadeskassignment` |
| PUT | `/workspaces/{workspaceId}/assignment` | Set a desk assignment | `setADeskAssignment` |
| GET | `/workspaces/{workspaceId}/qr_code` | Get a workspace QR code | `getWorkspaceQRCode` |
| GET | `/workspaces/{workspaceId}/reservations` | Get a workspace's reservations | `listReservations` |
| POST | `/workspaces/{workspaceId}/reservations` | Create a reservation | `createReservation` |
| DELETE | `/workspaces/{workspaceId}/reservations/{reservationId}` | Delete a reservation | `deleteReservation` |
| GET | `/workspaces/{workspaceId}/reservations/{reservationId}` | Get a workspace reservation by reservationId | `GETGetaworkspacereservationbyreservationID` |
| PATCH | `/workspaces/{workspaceId}/reservations/{reservationId}` | Update a reservation | `updateReservation` |
| GET | `/workspaces/{workspaceId}/reservations/{reservationId}/questionnaires` | List workspace reservation questionnaires | `Listworkspacereservationquestionnaires` |
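
Some literal paths in this table, such as `/workspaces/usage`, also fit the shape of `/workspaces/{workspaceId}`. When mapping a concrete URL back to its template (for mocks or request logging), one workable rule is to prefer the match with the fewest placeholders. The `match_template` helper and the `ws123` ID are hypothetical, and this is a client-side heuristic rather than a description of Zoom's own routing.

```python
from typing import Optional


def match_template(path: str, templates: list) -> Optional[str]:
    """Hypothetical helper: map a concrete path to its most literal template."""
    parts = path.split("/")
    candidates = []
    for template in templates:
        segments = template.split("/")
        if len(segments) != len(parts):
            continue
        # A placeholder matches any non-empty segment; a literal must match exactly.
        if all(s == p or (s.startswith("{") and p) for s, p in zip(segments, parts)):
            candidates.append(template)
    # Heuristic (assumption): fewer placeholders means a more specific match.
    return min(candidates, key=lambda t: t.count("{"), default=None)


TEMPLATES = [
    "/workspaces/{workspaceId}",
    "/workspaces/usage",
    "/workspaces/{workspaceId}/reservations",
]
usage = match_template("/workspaces/usage", TEMPLATES)      # "/workspaces/usage"
workspace = match_template("/workspaces/ws123", TEMPLATES)  # "/workspaces/{workspaceId}"
```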

### Zoom Rooms

| Method | Endpoint | Summary | Operation ID |
|--------|----------|---------|-------------|
| GET | `/rooms` | List Zoom Rooms | `listZoomRooms` |
| POST | `/rooms` | Add a Zoom Room | `addARoom` |
| GET | `/rooms/digital_signage` | List digital signage contents | `listDigitalSignageContent` |
| PATCH | `/rooms/events` | Update E911 digital signage | `manageE911signage` |
| PATCH | `/rooms/{id}/events` | Use Zoom Room controls | `ZoomRoomsControls` |
| GET | `/rooms/{id}/settings` | Get Zoom Room settings | `getZRSettings` |
| PATCH | `/rooms/{id}/settings` | Update Zoom Room settings | `updateZRSettings` |
| DELETE | `/rooms/{roomId}` | Delete a Zoom Room | `deleteAZoomRoom` |
| GET | `/rooms/{roomId}` | Get Zoom Room profile | `getZRProfile` |
| PATCH | `/rooms/{roomId}` | Update a Zoom Room profile | `updateRoomProfile` |
| GET | `/rooms/{roomId}/device_profiles` | List device profiles | `getRoomProfiles` |
| POST | `/rooms/{roomId}/device_profiles` | Create a device profile | `createRoomDeviceProfile` |
| GET | `/rooms/{roomId}/device_profiles/devices` | Get device information | `getRoomDevices` |
| DELETE | `/rooms/{roomId}/device_profiles/{deviceProfileId}` | Delete a device profile | `deleteRoomProfile` |
| GET | `/rooms/{roomId}/device_profiles/{deviceProfileId}` | Get a device profile | `getRoomProfile` |
| PATCH | `/rooms/{roomId}/device_profiles/{deviceProfileId}` | Update a device profile | `updateDeviceProfile` |
| GET | `/rooms/{roomId}/devices` | List Zoom Room devices | `listZRDevices` |
| PUT | `/rooms/{roomId}/location` | Change a Zoom Room's location | `changeZRLocation` |
| GET | `/rooms/{roomId}/sensor_data` | Get Zoom Room sensor data | `getZRSensorData` |
| GET | `/rooms/{roomId}/virtual_controller` | Get Zoom Rooms virtual controller URL | `getWebzrcUrl` |
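
List operations such as `listZoomRooms` may return results in pages. This sketch collects every page, assuming token-based pagination with `page_size` and `next_page_token` and a `rooms` array in the response; confirm those names on the operation page. The `list_all_rooms` helper, the `get_json` callable, and the sample data are hypothetical.

```python
from typing import Callable
from urllib.parse import urlencode


def list_all_rooms(get_json: Callable[[str], dict], page_size: int = 30) -> list:
    """Hypothetical helper: follow pagination tokens until none is returned."""
    rooms, token = [], ""
    while True:
        # Assumption: these query parameter and response field names apply to GET /rooms.
        query = {"page_size": page_size}
        if token:
            query["next_page_token"] = token
        page = get_json(f"/rooms?{urlencode(query)}")
        rooms.extend(page.get("rooms", []))
        token = page.get("next_page_token", "")
        if not token:
            return rooms


# Canned responses stand in for authenticated HTTP calls.
pages = {
    "/rooms?page_size=30": {"rooms": [{"id": "r1"}], "next_page_token": "t2"},
    "/rooms?page_size=30&next_page_token=t2": {"rooms": [{"id": "r2"}], "next_page_token": ""},
}
all_rooms = list_all_rooms(pages.__getitem__)
```

Passing the transport in as a callable keeps authentication and retries out of the pagination loop.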

### Zoom Rooms Account

| Method | Endpoint | Summary | Operation ID |
|--------|----------|---------|-------------|
| GET | `/rooms/account_profile` | Get Zoom Room account profile | `getZRAccountProfile` |
| PATCH | `/rooms/account_profile` | Update Zoom Room account profile | `updateZRAccProfile` |
| GET | `/rooms/account_settings` | Get Zoom Room account settings | `getZRAccountSettings` |
| PATCH | `/rooms/account_settings` | Update Zoom Room account settings | `updateZoomRoomAccSettings` |
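
Each account resource above pairs a GET with a PATCH. A common pattern is to read the current values and send only what changed, sketched here under the assumption that the PATCH accepts a partial JSON body and a bearer token. The `build_patch` helper and the `example_*` field names are hypothetical, not real Zoom settings.

```python
import json
import urllib.request
from typing import Optional

BASE_URL = "https://api.zoom.us/v2"


def build_patch(path: str, current: dict, desired: dict,
                access_token: str) -> Optional[urllib.request.Request]:
    """Hypothetical helper: build a PATCH containing only changed top-level keys."""
    changes = {key: value for key, value in desired.items() if current.get(key) != value}
    if not changes:
        return None  # nothing differs, so no call is needed
    return urllib.request.Request(
        BASE_URL + path,
        data=json.dumps(changes).encode("utf-8"),
        method="PATCH",
        # Assumption: partial JSON body and bearer authentication.
        headers={"Authorization": f"Bearer {access_token}",
                 "Content-Type": "application/json"},
    )


# Placeholder field names; "current" would come from getZRAccountSettings.
current = {"example_flag": False, "example_label": "HQ"}
desired = {"example_flag": True, "example_label": "HQ"}
patch = build_patch("/rooms/account_settings", current, desired, "YOUR_ACCESS_TOKEN")
```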

### Zoom Rooms Calendar

| Method | Endpoint | Summary | Operation ID |
|--------|----------|---------|-------------|
| GET | `/rooms/calendar/services` | List calendar services | `getCalendarServices` |
| DELETE | `/rooms/calendar/services/{serviceId}` | Delete a calendar service | `deleteACalendarService` |
| GET | `/rooms/calendar/services/{serviceId}/resources` | List calendar resources by calendar service | `getCalendarResourcesByServiceId` |
| POST | `/rooms/calendar/services/{serviceId}/resources` | Add a calendar resource to a calendar service | `addACalendarResourceToCalendarService` |
| DELETE | `/rooms/calendar/services/{serviceId}/resources/{resourceId}` | Delete a calendar resource | `deleteACalendarResource` |
| GET | `/rooms/calendar/services/{serviceId}/resources/{resourceId}` | Get a calendar resource by ID | `getCalendarResourceById` |
| PUT | `/rooms/calendar/services/{serviceId}/sync` | Start calendar service sync process | `syncACalendarService` |

### Zoom Rooms Content

| Method | Endpoint | Summary | Operation ID |
|--------|----------|---------|-------------|
| GET | `/rooms/content/background/contents` | List Zoom Rooms background image library contents | `ListZoomRoomsbackgroundimagelibrarycontents` |
| DELETE | `/rooms/content/background/contents/{contentId}` | Delete Zoom Rooms background image library content | `DeleteZoomRoomsBackgroundImageLibraryContent` |
| GET | `/rooms/content/background/contents/{contentId}` | Get Zoom Rooms background image library content | `GetZoomRoomsBackgroundImageLibraryContent` |
| GET | `/rooms/content/background/defaults` | List default Zoom Rooms background image library contents | `ListDefaultZoomRoomsBackgroundImageLibrarycontents` |
| GET | `/rooms/content/background/folders` | List Zoom Rooms background image library folders | `ListZoomRoomsBackgroundLibraryFolders` |
| POST | `/rooms/content/background/folders` | Add a Zoom Rooms background image library folder | `AddZoomRoomsBackgroundLibraryFolder` |
| DELETE | `/rooms/content/background/folders/{folderId}` | Delete a Zoom Rooms background image library folder | `DeleteZoomRoomsBackgroundLibraryFolder` |
| GET | `/rooms/content/background/folders/{folderId}` | Get a Zoom Rooms background image library folder | `GetZoomRoomsBackgroundLibraryFolder` |
| PATCH | `/rooms/content/background/folders/{folderId}` | Update a Zoom Rooms background image library folder | `UpdateaZoomRoomsBackgroundLibraryFolderName` |
| GET | `/rooms/content/digital_signage/contents` | List digital signage content items | `GETListdigitalsignagecontentitems` |
| POST | `/rooms/content/digital_signage/contents` | Add a digital signage URL | `AddadigitalsignageURL` |
| DELETE | `/rooms/content/digital_signage/contents/{contentId}` | Delete a digital signage content item | `Deleteadigitalsignagecontentitem` |
| GET | `/rooms/content/digital_signage/contents/{contentId}` | Get a digital signage content item | `Getdigitalsignagecontentitem` |
| PATCH | `/rooms/content/digital_signage/contents/{contentId}` | Update a digital signage content item's attributes | `Updateadigitalsignagecontentitemattributes` |
| POST | `/rooms/content/digital_signage/folders` | Add a digital signage content folder | `Addadigitalsignagecontentfolder` |
| DELETE | `/rooms/content/digital_signage/folders/{folderId}` | Delete a digital signage content folder | `Deleteadigitalsignagecontentfolder` |
| GET | `/rooms/content/digital_signage/folders/{folderId}` | Get a digital signage content folder | `Getdigitalsignagecontentfolderdetails` |
| PATCH | `/rooms/content/digital_signage/folders/{folderId}` | Update a digital signage content folder | `Updateadigitalsignagecontentfolder` |
| GET | `/rooms/content/digital_signage/playlists` | List digital signage library playlists | `ListDigitalSignagelibraryplaylists` |
| POST | `/rooms/content/digital_signage/playlists` | Add a digital signage library playlist | `AddaDigitalSignagelibraryplaylist` |
| DELETE | `/rooms/content/digital_signage/playlists/{playlistId}` | Delete a digital signage library playlist | `DeleteDigitalSignagelibraryplaylist` |
| GET | `/rooms/content/digital_signage/playlists/{playlistId}` | Get a digital signage library playlist | `GetDigitalSignagelibraryplaylist` |
| PATCH | `/rooms/content/digital_signage/playlists/{playlistId}` | Update a digital signage library playlist | `UpdateaDigitalSignagelibraryplaylist` |
| GET | `/rooms/content/digital_signage/playlists/{playlistId}/contents` | Get digital signage library playlist content items | `GetDigitalSignagelibraryplaylistcontentitems` |
| PUT | `/rooms/content/digital_signage/playlists/{playlistId}/contents` | Update digital signage library playlist content items | `UpdateDigitalSignagelibraryplaylistcontentitems` |
| GET | `/rooms/content/digital_signage/playlists/{playlistId}/rooms` | List digital signage library playlist published rooms | `ListDigitalSignagelibraryplaylistpublishedrooms` |
| PUT | `/rooms/content/digital_signage/playlists/{playlistId}/rooms` | Update digital signage library playlist published rooms | `UpdateDigitalSignagelibraryplaylistpublishedrooms` |
| POST | `/zrbackground/files` | Add Zoom Rooms background image library content | `AddZoomRoomsBackgroundImageLibraryContent` |
| PUT | `/zrbackground/files` | Update Zoom Rooms background image library content | `UpdateZoomRoomsBackgroundImageLibraryContent` |
| POST | `/zrdigitalsignage/files` | Add a digital signage image or video | `Adddigitalsignageimageorvideo` |
| PUT | `/zrdigitalsignage/files` | Update a digital signage image or video file | `Updateadigitalsignageimageorvideofile` |

### Zoom Rooms Devices

| Method | Endpoint | Summary | Operation ID |
|--------|----------|---------|-------------|
| DELETE | `/rooms/{roomId}/devices/{deviceId}` | Delete a Zoom Room user device | `deleteDevice` |
| PUT | `/rooms/{roomId}/devices/{deviceId}/app_version` | Change Zoom Rooms app version | `changeZoomRoomsAppVersion` |

### Zoom Rooms Location

| Method | Endpoint | Summary | Operation ID |
|--------|----------|---------|-------------|
| GET | `/rooms/locations` | List Zoom Room locations | `listZRLocations` |
| POST | `/rooms/locations` | Add a location | `addAZRLocation` |
| GET | `/rooms/locations/structure` | Get Zoom Room location structure | `getZRLocationStructure` |
| PUT | `/rooms/locations/structure` | Update Zoom Rooms location structure | `updateZoomRoomsLocationStructure` |
| DELETE | `/rooms/locations/{locationId}` | Delete a location | `deleteAZRLocation` |
| GET | `/rooms/locations/{locationId}` | Get Zoom Room location profile | `getZRLocationProfile` |
| PATCH | `/rooms/locations/{locationId}` | Update Zoom Room location profile | `updateZRLocationProfile` |
| PUT | `/rooms/locations/{locationId}/location` | Change the assigned parent location | `changeParentLocation` |
| GET | `/rooms/locations/{locationId}/settings` | Get location settings | `getZRLocationSettings` |
| PATCH | `/rooms/locations/{locationId}/settings` | Update location settings | `updateZRLocationSettings` |

### Zoom Rooms Tags

| Method | Endpoint | Summary | Operation ID |
|--------|----------|---------|-------------|
| PATCH | `/rooms/locations/{locationId}/tags` | Assign tags to Zoom Rooms by location ID | `AssignTagsToZoomRoomsByLocationID` |
| GET | `/rooms/tags` | List all Zoom Room tags | `listZoomRoomTags` |
| POST | `/rooms/tags` | Create a Zoom Room tag | `createZoomRoomTag` |
| DELETE | `/rooms/tags/{tagId}` | Delete a tag | `deleteZoomRoomTag` |
| PATCH | `/rooms/tags/{tagId}` | Edit a tag | `editZoomRoomTag` |
| DELETE | `/rooms/{roomId}/tags` | Unassign tags from a Zoom Room | `unassignZoomRoomTag` |
| PATCH | `/rooms/{roomId}/tags` | Assign tags to a Zoom Room | `AssignTagsToAZoomRoom` |
