# Zoom Scheduler API

Authoritative endpoint inventory for Scheduler. This file mirrors the official Zoom API Hub OpenAPI document for this product area.

## Canonical Source

- OpenAPI JSON: https://developers.zoom.us/api-hub/scheduler/methods/endpoints.json
- Base URL: `https://api.zoom.us/v2`
- Authentication details: [authentication.md](authentication.md)
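
Every endpoint path in this file is relative to the base URL. The minimal sketch below joins the two and attaches credentials, assuming an OAuth access token sent as a bearer token (confirm against [authentication.md](authentication.md)). The `build_request` helper and the token value are hypothetical.

```python
import urllib.request

BASE_URL = "https://api.zoom.us/v2"


def build_request(method: str, path: str, token: str) -> urllib.request.Request:
    """Hypothetical helper: build (but do not send) an authenticated request."""
    if not path.startswith("/"):
        raise ValueError("path must start with '/'")
    return urllib.request.Request(
        BASE_URL + path,  # plain concatenation keeps the /v2 prefix
        method=method,
        # Assumption: the access token is sent as a bearer token.
        headers={"Authorization": f"Bearer {token}"},
    )


# "ACCESS_TOKEN" is a placeholder, not a real credential.
req = build_request("GET", "/scheduler/schedules", "ACCESS_TOKEN")
print(req.get_method(), req.full_url)
```

Concatenation is deliberate: `urllib.parse.urljoin` treats a leading `/` as an absolute path and would drop the `/v2` segment. Pass the request to `urllib.request.urlopen` to send it.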

## Notes

- Endpoint methods and paths below are generated from the official Zoom API Hub `paths` object.
- Scopes are defined per operation and often use granular names. Check the operation's API Hub page for the exact scopes before implementing a call.
- Use this file for endpoint discovery and inventory. Use `../examples/` for orchestration patterns, not as the canonical source of path names.

## Coverage

| Metric | Value |
|--------|-------|
| Endpoint operations | 21 |
| Path templates | 13 |
| Tags | 9 |

## Tag Index

| Tag | Operations |
|-----|------------|
| analytics | 1 |
| availability | 5 |
| Routing Forms | 1 |
| scheduled events | 5 |
| schedules | 5 |
| scheduling links | 1 |
| shares | 1 |
| team | 1 |
| users | 1 |
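
The Coverage and Tag Index counts can be recomputed from the OpenAPI `paths` object to check whether this inventory has drifted. The sketch below assumes standard OpenAPI structure, with a `tags` array on each operation. The `summarize` helper is hypothetical, and the sample is a trimmed fragment built from three of the path templates in this file.

```python
from collections import Counter

HTTP_METHODS = {"get", "put", "post", "delete", "options", "head", "patch", "trace"}


def summarize(paths: dict) -> dict:
    """Hypothetical helper: count operations, path templates, and tags."""
    per_tag = Counter()
    operations = 0
    for path_item in paths.values():
        for key, operation in path_item.items():
            if key not in HTTP_METHODS:
                continue  # skip non-operation keys such as `parameters`
            operations += 1
            # Assumption: each operation carries a `tags` array.
            per_tag.update(operation.get("tags", []))
    return {
        "operations": operations,
        "path_templates": len(paths),
        "tags": len(per_tag),
        "per_tag": dict(per_tag),
    }


# Trimmed fragment for illustration; not the full document.
availability = {"tags": ["availability"]}
sample_paths = {
    "/scheduler/availability": {"get": availability, "post": availability},
    "/scheduler/availability/{availabilityId}": {
        "parameters": [],
        "delete": availability,
        "get": availability,
        "patch": availability,
    },
    "/scheduler/users/{userId}": {"get": {"tags": ["users"]}},
}
summary = summarize(sample_paths)
print(summary)
```

To check the full inventory, load the OpenAPI JSON listed under Canonical Source and pass its `paths` value to `summarize`.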

## Endpoints by Tag

### analytics

| Method | Endpoint | Summary | Operation ID |
|--------|----------|---------|-------------|
| GET | `/scheduler/analytics` | Report analytics | `report_analytics` |

### availability

| Method | Endpoint | Summary | Operation ID |
|--------|----------|---------|-------------|
| GET | `/scheduler/availability` | List availability | `list_availability` |
| POST | `/scheduler/availability` | Insert availability | `insert_availability` |
| DELETE | `/scheduler/availability/{availabilityId}` | Delete availability | `delete_availability` |
| GET | `/scheduler/availability/{availabilityId}` | Get availability | `get_availability` |
| PATCH | `/scheduler/availability/{availabilityId}` | Patch availability | `patch_availability` |
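
The availability operations split across a collection path (list, insert) and an item path (get, patch, delete). A minimal sketch of that split follows, assuming bearer-token authentication and JSON request bodies. The helper and the ID are hypothetical; take the real body schema from the API Hub operation page.

```python
import json
import urllib.request
from typing import Optional
from urllib.parse import quote

COLLECTION_URL = "https://api.zoom.us/v2/scheduler/availability"


def availability_request(
    method: str,
    token: str,
    availability_id: Optional[str] = None,
    body: Optional[dict] = None,
) -> urllib.request.Request:
    """Hypothetical helper: target the collection, or one item if an ID is given."""
    url = COLLECTION_URL
    if availability_id is not None:
        url += "/" + quote(availability_id, safe="")
    headers = {"Authorization": f"Bearer {token}"}  # assumption: bearer auth
    data = None
    if body is not None:
        data = json.dumps(body).encode("utf-8")  # assumption: JSON body
        headers["Content-Type"] = "application/json"
    return urllib.request.Request(url, data=data, headers=headers, method=method)


# Hypothetical token and ID; fill in the bodies from the API Hub operation page.
insert_body: dict = {}
patch_body: dict = {}
insert = availability_request("POST", "ACCESS_TOKEN", body=insert_body)
patch = availability_request("PATCH", "ACCESS_TOKEN", "avail-1", patch_body)
delete = availability_request("DELETE", "ACCESS_TOKEN", "avail-1")
```

The schedules tag has the same five-operation shape, so the pattern carries over with a different collection URL.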

### Routing Forms

| Method | Endpoint | Summary | Operation ID |
|--------|----------|---------|-------------|
| GET | `/scheduler/routing/forms/{formId}/response/{responseId}` | Get routing response | `Getroutingresponse` |
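
This path takes two parameters, and both must be substituted before the call. The sketch below fills a template and percent-encodes each value so that a reserved character cannot change the path structure. The `expand_path` helper and both IDs are hypothetical.

```python
import re
from urllib.parse import quote


def expand_path(template: str, **params: str) -> str:
    """Hypothetical helper: replace each {name} with its encoded value.

    Raises KeyError if a placeholder has no matching argument.
    """
    return re.sub(
        r"\{(\w+)\}",
        # safe="" also encodes "/", keeping each value in a single segment.
        lambda match: quote(str(params[match.group(1)]), safe=""),
        template,
    )


# Hypothetical IDs; the second contains "/" to show the encoding.
path = expand_path(
    "/scheduler/routing/forms/{formId}/response/{responseId}",
    formId="form-123",
    responseId="resp/456",
)
print(path)  # /scheduler/routing/forms/form-123/response/resp%2F456
```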

### scheduled events

| Method | Endpoint | Summary | Operation ID |
|--------|----------|---------|-------------|
| GET | `/scheduler/events` | List scheduled events | `list_scheduled_events` |
| DELETE | `/scheduler/events/{eventId}` | Delete scheduled events | `delete_scheduled_events` |
| GET | `/scheduler/events/{eventId}` | Get scheduled events | `get_scheduled_events` |
| PATCH | `/scheduler/events/{eventId}` | Patch scheduled events | `patch_scheduled_events` |
| GET | `/scheduler/events/{eventId}/attendees/{attendeeId}` | Get scheduled event attendee | `get_scheduled_event_attendee` |

### schedules

| Method | Endpoint | Summary | Operation ID |
|--------|----------|---------|-------------|
| GET | `/scheduler/schedules` | List schedules | `list_schedules` |
| POST | `/scheduler/schedules` | Insert schedules | `insert_schedule` |
| DELETE | `/scheduler/schedules/{scheduleId}` | Delete schedules | `delete_schedules` |
| GET | `/scheduler/schedules/{scheduleId}` | Get schedules | `get_schedule` |
| PATCH | `/scheduler/schedules/{scheduleId}` | Patch schedules | `patch_schedule` |

### scheduling links

| Method | Endpoint | Summary | Operation ID |
|--------|----------|---------|-------------|
| POST | `/scheduler/schedules/single_use_link` | Single use link | `single_use_link` |
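
The literal path `/scheduler/schedules/single_use_link` also fits the template `/scheduler/schedules/{scheduleId}`. Code that maps a concrete path back to its template (for logging or mocking, for example) should try literal paths first, which is the precedence OpenAPI specifies. The `match_template` helper and the sample ID in this sketch are hypothetical.

```python
import re
from typing import Optional

TEMPLATES = [
    "/scheduler/schedules",
    "/scheduler/schedules/{scheduleId}",
    "/scheduler/schedules/single_use_link",
]


def match_template(path: str) -> Optional[str]:
    """Hypothetical helper: return the matching template with the fewest placeholders."""
    for template in sorted(TEMPLATES, key=lambda t: t.count("{")):
        # A placeholder matches exactly one segment; other segments match literally.
        segments = [
            "[^/]+" if segment.startswith("{") else re.escape(segment)
            for segment in template.split("/")
        ]
        if re.fullmatch("/".join(segments), path):
            return template
    return None


print(match_template("/scheduler/schedules/single_use_link"))
print(match_template("/scheduler/schedules/sched-42"))  # hypothetical ID
```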

### shares

| Method | Endpoint | Summary | Operation ID |
|--------|----------|---------|-------------|
| POST | `/scheduler/shares` | Create shares | `create_shares` |

### team

| Method | Endpoint | Summary | Operation ID |
|--------|----------|---------|-------------|
| GET | `/scheduler/teams` | List team | `Listteam` |

### users

| Method | Endpoint | Summary | Operation ID |
|--------|----------|---------|-------------|
| GET | `/scheduler/users/{userId}` | Get user | `get_user` |
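
All endpoint tables share one four-column layout, so the inventory can be loaded as a lookup keyed by operation ID. This sketch assumes that layout stays stable; the `parse_inventory` helper is hypothetical and the sample rows are copied from this file.

```python
METHODS = {"GET", "POST", "PUT", "PATCH", "DELETE"}


def parse_inventory(markdown: str) -> dict:
    """Hypothetical helper: map operation ID to (method, path template)."""
    operations = {}
    for line in markdown.splitlines():
        cells = [c.strip().strip("`") for c in line.strip().strip("|").split("|")]
        # Assumption: columns are Method, Endpoint, Summary, Operation ID.
        # Header, separator, and prose lines fail this check and are skipped.
        if len(cells) == 4 and cells[0] in METHODS:
            method, path, _summary, operation_id = cells
            operations[operation_id] = (method, path)
    return operations


sample = """
| Method | Endpoint | Summary | Operation ID |
|--------|----------|---------|-------------|
| GET | `/scheduler/teams` | List team | `Listteam` |
| GET | `/scheduler/users/{userId}` | Get user | `get_user` |
"""
inventory = parse_inventory(sample)
print(inventory["get_user"])  # ('GET', '/scheduler/users/{userId}')
```

Operation IDs do not follow one naming style (`Listteam` and `Getroutingresponse` differ from the snake_case majority), so look them up verbatim instead of deriving them from the summary.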
