# Zoom SCIM2 API

Authoritative endpoint inventory for SCIM2. This file mirrors the official Zoom API Hub OpenAPI document for this product area.

## Canonical Source

- OpenAPI JSON: https://developers.zoom.us/api-hub/scim2/methods/endpoints.json
- Base URL: `https://api.zoom.us`
- Authentication details: [authentication.md](authentication.md)

## Notes

- Endpoint methods and paths below are generated from the official Zoom API Hub `paths` object.
- Scopes are defined per operation and frequently use granular names. Check the API Hub operation page for the exact scopes before implementing a call.
- Use this file for endpoint discovery and inventory. Use `../examples/` for orchestration patterns, not as the canonical source of path names.
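
To check this inventory against the canonical source, the rows and counts can be rebuilt from the `paths` object. This is a minimal sketch, assuming the JSON follows the standard OpenAPI layout (`paths`, then a path template, then an HTTP method with `tags`, `summary`, and `operationId`). The helpers `build_inventory` and `coverage` are hypothetical, and `SAMPLE_SPEC` is a hand-written fragment, not the real document.

```python
from collections import Counter

# Keys of an OpenAPI path item that are operations; others (e.g. "parameters") are skipped.
HTTP_METHODS = {"get", "put", "post", "delete", "options", "head", "patch", "trace"}


def build_inventory(spec):
    """Hypothetical helper: one (tag, method, path, summary, operationId) row per operation."""
    rows = []
    for path, item in spec["paths"].items():
        for method, op in item.items():
            if method not in HTTP_METHODS:
                continue
            # Assumption: the first tag decides the section an operation is listed under.
            tag = (op.get("tags") or ["Untagged"])[0]
            rows.append((tag, method.upper(), path,
                         op.get("summary", ""), op.get("operationId", "")))
    # Sort by tag, then path, then method.
    return sorted(rows, key=lambda r: (r[0], r[2], r[1]))


def coverage(rows):
    """Hypothetical helper: operation, path-template, and per-tag counts."""
    return {
        "operations": len(rows),
        "path_templates": len({r[2] for r in rows}),
        "tags": dict(Counter(r[0] for r in rows)),
    }


# Hand-written fragment for illustration only.
SAMPLE_SPEC = {
    "paths": {
        "/scim2/Users": {
            "post": {"tags": ["User"], "summary": "Create a user",
                     "operationId": "userScim2Create"},
            "get": {"tags": ["User"], "summary": "List users",
                    "operationId": "userSCIM2List"},
        },
        "/scim2/Groups/{groupId}": {
            "parameters": [],  # not an operation
            "get": {"tags": ["Group"], "summary": "Get a group",
                    "operationId": "groupSCIM2Get"},
        },
    }
}

inventory = build_inventory(SAMPLE_SPEC)
print(coverage(inventory))
```

Running the same helpers on the downloaded `endpoints.json` should reproduce the Coverage and Tag Index values; a mismatch suggests the upstream document has changed.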

## Coverage

| Metric | Value |
|--------|-------|
| Endpoint operations | 11 |
| Path templates | 4 |
| Tags | 2 |

## Tag Index

| Tag | Operations |
|-----|------------|
| Group | 5 |
| User | 6 |

## Endpoints by Tag

### Group

| Method | Endpoint | Summary | Operation ID |
|--------|----------|---------|-------------|
| GET | `/scim2/Groups` | List groups | `groupSCIM2List` |
| POST | `/scim2/Groups` | Create a group | `groupScim2Create` |
| DELETE | `/scim2/Groups/{groupId}` | Delete a group | `groupSCIM2Delete` |
| GET | `/scim2/Groups/{groupId}` | Get a group | `groupSCIM2Get` |
| PATCH | `/scim2/Groups/{groupId}` | Update a group | `groupSCIM2Update` |

### User

| Method | Endpoint | Summary | Operation ID |
|--------|----------|---------|-------------|
| GET | `/scim2/Users` | List users | `userSCIM2List` |
| POST | `/scim2/Users` | Create a user | `userScim2Create` |
| DELETE | `/scim2/Users/{userId}` | Delete a user | `userSCIM2Delete` |
| GET | `/scim2/Users/{userId}` | Get a user | `userSCIM2Get` |
| PATCH | `/scim2/Users/{userId}` | Deactivate a user | `userADSCIM2Deactivate` |
| PUT | `/scim2/Users/{userId}` | Update a user | `userSCIM2Update` |
