# Zoom Tasks API

Authoritative endpoint inventory for Tasks. This file mirrors the official Zoom API Hub OpenAPI document for this product area.

## Canonical Source

- OpenAPI JSON: https://developers.zoom.us/api-hub/tasks/methods/endpoints.json
- Base URL: `https://api.zoom.us/v2`
- Authentication details: [authentication.md](authentication.md)
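
A minimal sketch of how the base URL combines with the path templates listed in this file. It builds a request without sending it. `build_request` is a hypothetical helper, and the `Authorization: Bearer` header assumes an OAuth access token obtained as described in [authentication.md](authentication.md).

```python
from urllib.parse import quote
from urllib.request import Request

BASE_URL = "https://api.zoom.us/v2"


def build_request(method, template, token, **params):
    """Hypothetical helper: expand a path template into an unsent request."""
    # Percent-encode each value so it stays inside one path segment.
    encoded = {name: quote(str(value), safe="") for name, value in params.items()}
    url = BASE_URL + template.format(**encoded)
    # Assumption: the token is an OAuth access token sent as a bearer token.
    return Request(url, method=method, headers={"Authorization": f"Bearer {token}"})


# "abc/123" and "ACCESS_TOKEN" are placeholder values.
req = build_request("GET", "/tasks/items/{taskId}", "ACCESS_TOKEN", taskId="abc/123")
print(req.get_method(), req.full_url)
# GET https://api.zoom.us/v2/tasks/items/abc%2F123
```

Passing the result to `urllib.request.urlopen` would send it.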

## Notes

- Endpoint methods and paths below are generated from the official Zoom API Hub `paths` object.
- Scopes are defined per operation and are frequently granular. Check the API Hub operation page for the exact scope names before implementation.
- Use this file for endpoint discovery and inventory. Use `../examples/` for orchestration patterns, not as the canonical source of path names.

## Coverage

| Metric | Value |
|--------|-------|
| Endpoint operations | 14 |
| Path templates | 8 |
| Tags | 4 |

## Tag Index

| Tag | Operations |
|-----|------------|
| Assignee | 3 |
| Collaborator | 3 |
| Comment | 3 |
| Tasks | 5 |
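
The Coverage and Tag Index counts can be re-derived from the OpenAPI `paths` object to check whether this file has drifted. The sketch below assumes the document follows the usual OpenAPI layout (lowercase method keys, a `tags` list per operation). `summarize` and the trimmed `sample` input are hypothetical.

```python
from collections import Counter

# Path items can also hold non-operation keys such as "parameters".
HTTP_METHODS = {"get", "put", "post", "delete", "options", "head", "patch", "trace"}


def summarize(spec):
    """Hypothetical helper: count operations, path templates, and tags."""
    paths = spec["paths"]
    operations = 0
    tags = Counter()
    for item in paths.values():
        for method, operation in item.items():
            if method not in HTTP_METHODS:
                continue
            operations += 1
            # Assumption: each operation lists its tags under "tags".
            tags.update(operation.get("tags", []))
    return {"operations": operations, "path_templates": len(paths), "tags": dict(tags)}


# Hypothetical trimmed input, not the full Tasks document.
sample = {
    "paths": {
        "/tasks/items": {
            "get": {"tags": ["Tasks"]},
            "post": {"tags": ["Tasks"]},
        },
        "/tasks/items/{taskId}/comments": {
            "parameters": [],
            "get": {"tags": ["Comment"]},
        },
    }
}
print(summarize(sample))
# {'operations': 3, 'path_templates': 2, 'tags': {'Tasks': 2, 'Comment': 1}}
```

Run against the full OpenAPI JSON, the result should match the tables above (14 operations, 8 path templates, 4 tags) unless the API has changed.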

## Endpoints by Tag

### Assignee

| Method | Endpoint | Summary | Operation ID |
|--------|----------|---------|-------------|
| GET | `/tasks/items/{taskId}/assignees` | Get assignees of a task | `GetAssigneesOfATask` |
| POST | `/tasks/items/{taskId}/assignees` | Add assignees to a task | `addTasksAssignees` |
| DELETE | `/tasks/items/{taskId}/assignees/{userId}` | Remove assignee from task | `removeTaskAssignee` |
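
No operation above replaces the whole assignee list, so one way to reach a desired set is to diff it against the current one. In this sketch `plan_assignee_sync` is a hypothetical helper, the current IDs are assumed to come from the GET call, and a single POST is assumed to accept several users.

```python
from urllib.parse import quote


def plan_assignee_sync(task_id, current_ids, desired_ids):
    """Hypothetical helper: return (method, path, user_ids) calls to make."""
    base = f"/tasks/items/{quote(task_id, safe='')}/assignees"
    current, desired = set(current_ids), set(desired_ids)
    calls = []
    to_add = sorted(desired - current)
    if to_add:
        # Assumption: one POST can carry all new assignees.
        calls.append(("POST", base, to_add))
    for user_id in sorted(current - desired):
        # DELETE names one user in the path, so each removal is its own call.
        calls.append(("DELETE", f"{base}/{quote(user_id, safe='')}", None))
    return calls


# Task and user IDs are placeholders.
for call in plan_assignee_sync("task1", ["u1", "u2"], ["u2", "u3"]):
    print(call)
# ('POST', '/tasks/items/task1/assignees', ['u3'])
# ('DELETE', '/tasks/items/task1/assignees/u1', None)
```

Adding before removing avoids briefly leaving the task with no assignee when the whole set changes.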

### Collaborator

| Method | Endpoint | Summary | Operation ID |
|--------|----------|---------|-------------|
| GET | `/tasks/items/{taskId}/collaborators` | Get collaborators of a task | `Getcollaboratorsofatask` |
| POST | `/tasks/items/{taskId}/collaborators` | Add collaborators to a task | `addTasksCollaborators` |
| DELETE | `/tasks/items/{taskId}/collaborators/{userId}` | Remove collaborator from task | `removeTaskCollaborator` |
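
A sketch of an unsent `addTasksCollaborators` request. This inventory does not list request bodies, so take the payload keys from the API Hub operation page. `add_collaborators_request` is a hypothetical helper.

```python
import json
from urllib.parse import quote
from urllib.request import Request

BASE_URL = "https://api.zoom.us/v2"


def add_collaborators_request(task_id, payload, token):
    """Hypothetical helper: build (but do not send) the POST request."""
    url = f"{BASE_URL}/tasks/items/{quote(task_id, safe='')}/collaborators"
    return Request(
        url,
        data=json.dumps(payload).encode("utf-8"),
        method="POST",
        # Bearer token auth and a JSON request body.
        headers={
            "Authorization": f"Bearer {token}",
            "Content-Type": "application/json",
        },
    )


# Empty placeholder: fill in from the real schema before sending.
payload = {}
req = add_collaborators_request("task1", payload, "ACCESS_TOKEN")
print(req.get_method(), req.full_url)
# POST https://api.zoom.us/v2/tasks/items/task1/collaborators
```

Taking the payload as an argument keeps the request schema out of the helper.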

### Comment

| Method | Endpoint | Summary | Operation ID |
|--------|----------|---------|-------------|
| GET | `/tasks/items/{taskId}/comments` | Get a task's comments | `GetAV1TasksComment` |
| POST | `/tasks/items/{taskId}/comments` | Add a comment to task | `addComment` |
| DELETE | `/tasks/items/{taskId}/comments/{commentId}` | Delete a task's comment | `DeleteTaskComment` |
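
The table lists no update operation for comments. One possible workaround, sketched here, is to post the new text and then delete the old comment. `replace_comment` and the injected `send` callable are hypothetical, and `send` is assumed to raise an exception when a call fails.

```python
from urllib.parse import quote


def replace_comment(send, task_id, old_comment_id, payload):
    """Hypothetical helper: add a new comment, then delete the old one."""
    base = f"/tasks/items/{quote(task_id, safe='')}/comments"
    # Assumption: send() raises on failure, so a failed POST skips the DELETE.
    created = send("POST", base, payload)
    send("DELETE", f"{base}/{quote(old_comment_id, safe='')}", None)
    return created


log = []


def fake_send(method, path, body):
    """Hypothetical stand-in transport that only records each call."""
    log.append((method, path))
    return body


# Empty placeholder payload: fill in from the API Hub operation page.
replace_comment(fake_send, "task1", "c9", {})
print(log)
# [('POST', '/tasks/items/task1/comments'), ('DELETE', '/tasks/items/task1/comments/c9')]
```

The replacement is a separate comment, so expect its `commentId` to differ from the original.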

### Tasks

| Method | Endpoint | Summary | Operation ID |
|--------|----------|---------|-------------|
| GET | `/tasks/items` | List tasks | `getMyTasks` |
| POST | `/tasks/items` | Create a new task | `createTask` |
| DELETE | `/tasks/items/{taskId}` | Delete a task | `deleteTask` |
| GET | `/tasks/items/{taskId}` | Get task details | `getTaskDetail` |
| PATCH | `/tasks/items/{taskId}` | Update task fields | `updateTask` |
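
A minimal sketch of an unsent `updateTask` request that carries only the changed fields as a JSON body with a bearer token. `build_update_request` is hypothetical, and `FIELD_A` and `FIELD_B` are placeholders for field names from the API Hub operation page.

```python
import json
from urllib.parse import quote
from urllib.request import Request

BASE_URL = "https://api.zoom.us/v2"


def build_update_request(task_id, before, after, token):
    """Hypothetical helper: return a PATCH request, or None if nothing changed."""
    # Keep fields that are new or whose value differs from the fetched task.
    changes = {k: v for k, v in after.items() if k not in before or before[k] != v}
    if not changes:
        return None
    return Request(
        f"{BASE_URL}/tasks/items/{quote(task_id, safe='')}",
        data=json.dumps(changes).encode("utf-8"),
        method="PATCH",
        # Bearer token auth and a JSON body.
        headers={
            "Authorization": f"Bearer {token}",
            "Content-Type": "application/json",
        },
    )


# Placeholder field names and values.
before = {"FIELD_A": "same", "FIELD_B": "old"}
after = {"FIELD_A": "same", "FIELD_B": "new"}
req = build_update_request("task1", before, after, "ACCESS_TOKEN")
print(req.get_method(), req.data.decode("utf-8"))
# PATCH {"FIELD_B": "new"}
```

Here `before` would come from `getTaskDetail`. Sending only the diff lowers the chance of overwriting fields that someone else edited in the meantime.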
