# Zoom Team Chat API

Authoritative endpoint inventory for Team Chat. This file mirrors the official Zoom API Hub OpenAPI document for this product area.

## Canonical Source

- OpenAPI JSON: https://developers.zoom.us/api-hub/team-chat/methods/endpoints.json
- Base URL: `https://api.zoom.us/v2`
- Authentication details: [authentication.md](authentication.md)
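
A minimal sketch of how a path template from this inventory combines with the base URL. The `build_request` helper and the `ACCESS_TOKEN` and `abc123` values are hypothetical. The bearer-token header is an assumption to confirm against [authentication.md](authentication.md). The code builds the request but does not send it.

```python
import re
from urllib.parse import quote
from urllib.request import Request

BASE_URL = "https://api.zoom.us/v2"


def build_request(method: str, template: str, token: str, **params: str) -> Request:
    """Hypothetical helper: expand a path template and attach credentials."""
    # Percent-encode each value so characters such as "@" or "/" stay inside one segment.
    path = re.sub(r"\{(\w+)\}", lambda m: quote(params[m.group(1)], safe=""), template)
    # Assumption: the API accepts an OAuth access token as a bearer token.
    headers = {"Authorization": f"Bearer {token}"}
    return Request(BASE_URL + path, method=method, headers=headers)


req = build_request(
    "GET", "/chat/channels/{channelId}/members", "ACCESS_TOKEN", channelId="abc123"
)
print(req.get_method(), req.full_url)
# GET https://api.zoom.us/v2/chat/channels/abc123/members
```

A missing placeholder value raises `KeyError`, so a malformed URL fails before any network call.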

## Notes

- Endpoint methods and paths below are generated from the official Zoom API Hub `paths` object.
- Scopes are defined per operation and are often granular. Check the operation's API Hub page for the exact scopes before implementing a call.
- Use this file for endpoint discovery and inventory. Use `../examples/` for orchestration patterns, not as the canonical source of path names.
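
A minimal sketch of flattening a `paths` object into method, path, summary, and operation ID rows, with any declared scopes attached. It assumes the document follows the standard OpenAPI layout and lists scopes under `security`. The API Hub file may record granular scopes elsewhere. The `inventory` function, the `oauth` scheme name, and the `example:read` scope are hypothetical.

```python
HTTP_METHODS = {"get", "put", "post", "delete", "options", "head", "patch", "trace"}


def inventory(spec: dict) -> list:
    """Hypothetical helper: return one row per operation in the paths object."""
    rows = []
    for path, item in spec["paths"].items():
        for method, op in item.items():
            # Path items can also hold non-operation keys such as "parameters".
            if method not in HTTP_METHODS:
                continue
            # Assumption: scopes live in standard OpenAPI security requirements,
            # where an operation-level list overrides the top-level one.
            security = op.get("security", spec.get("security", []))
            scopes = sorted({s for req in security for names in req.values() for s in names})
            rows.append(
                (method.upper(), path, op.get("summary", ""), op.get("operationId", ""), scopes)
            )
    return rows


# Hypothetical excerpt; the scheme and scope names are placeholders.
sample = {
    "paths": {
        "/chat/emoji": {
            "parameters": [],
            "get": {
                "summary": "List custom emojis",
                "operationId": "listCustomEmojis",
                "security": [{"oauth": ["example:read"]}],
            },
        }
    }
}
rows = inventory(sample)
```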

## Coverage

| Metric | Value |
|--------|-------|
| Endpoint operations | 107 |
| Path templates | 69 |
| Tags | 16 |

## Tag Index

| Tag | Operations |
|-----|------------|
| Chat Channel Mention Group | 7 |
| Chat Channels | 16 |
| Chat Channels (Account-level) | 16 |
| Chat Emoji | 3 |
| Chat Files | 4 |
| Chat Messages | 15 |
| Chat Migration | 7 |
| Chat Reminder | 3 |
| Chat Sessions | 2 |
| Contacts | 3 |
| IM Chat | 1 |
| IM Groups | 8 |
| Invitations | 1 |
| Legal Hold | 6 |
| Reports | 2 |
| Shared Spaces | 13 |
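
The Coverage and Tag Index figures can be recomputed from the `paths` object to check whether this file has drifted from the source. This is a minimal sketch that assumes standard OpenAPI `tags` arrays on each operation. The `coverage` function and the trimmed `excerpt` are hypothetical.

```python
from collections import Counter

HTTP_METHODS = {"get", "put", "post", "delete", "options", "head", "patch", "trace"}


def coverage(spec: dict) -> dict:
    """Hypothetical helper: count operations, path templates, and operations per tag."""
    per_tag = Counter()
    operations = 0
    for item in spec["paths"].values():
        for method, op in item.items():
            if method in HTTP_METHODS:
                operations += 1
                # Assumption: each operation lists its tags in a standard "tags" array.
                per_tag.update(op.get("tags", []))
    return {
        "operations": operations,
        "paths": len(spec["paths"]),
        "tags": len(per_tag),
        "per_tag": dict(per_tag),
    }


# Hypothetical excerpt built from two path templates in this inventory.
excerpt = {
    "paths": {
        "/chat/channels": {"get": {"tags": ["Chat Channels (Account-level)"]}},
        "/chat/users/{userId}/channels": {
            "get": {"tags": ["Chat Channels"]},
            "post": {"tags": ["Chat Channels"]},
            "delete": {"tags": ["Chat Channels (Account-level)"]},
        },
    }
}
stats = coverage(excerpt)
print(stats["operations"], stats["paths"], stats["tags"])  # 4 2 2
```

One path template can carry several methods, and those methods can fall under different tags. This is why the 107 operations map to only 69 path templates.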

## Endpoints by Tag

### Chat Channel Mention Group

| Method | Endpoint | Summary | Operation ID |
|--------|----------|---------|-------------|
| GET | `/chat/channels/{channelId}/mention_group` | List channel mention groups | `getChannelMentionGroup` |
| POST | `/chat/channels/{channelId}/mention_group` | Create a channel mention group | `createChannelMentionGroup` |
| DELETE | `/chat/channels/{channelId}/mention_group/{mentionGroupId}` | Delete a channel mention group | `deleteAChannelMentionGroup` |
| PATCH | `/chat/channels/{channelId}/mention_group/{mentionGroupId}` | Update a channel mention group's information | `updateChannelMentionGroup` |
| DELETE | `/chat/channels/{channelId}/mention_group/{mentionGroupId}/members` | Remove channel mention group members | `removeChannelMentionGroupMembers` |
| GET | `/chat/channels/{channelId}/mention_group/{mentionGroupId}/members` | List the members of a mention group | `listTheMembersOfMentionGroup` |
| POST | `/chat/channels/{channelId}/mention_group/{mentionGroupId}/members` | Add channel members to a mention group | `addAChannelMembersToMentionGroup` |

### Chat Channels

| Method | Endpoint | Summary | Operation ID |
|--------|----------|---------|-------------|
| GET | `/chat/activities/channels` | List channel activity logs | `listAllChannelActivityLogs` |
| PATCH | `/chat/channels/events` | Perform operations on channels | `PerformOperationsOnChannels` |
| DELETE | `/chat/channels/{channelId}` | Delete a channel | `deleteUserLevelChannel` |
| GET | `/chat/channels/{channelId}` | Get a channel | `getUserLevelChannel` |
| PATCH | `/chat/channels/{channelId}` | Update a channel | `updateUserLevelChannel` |
| DELETE | `/chat/channels/{channelId}/members` | Batch remove members from a channel | `batchRemoveChannelMembers` |
| GET | `/chat/channels/{channelId}/members` | List channel members | `listUserLevelChannelMembers` |
| POST | `/chat/channels/{channelId}/members` | Invite channel members | `InviteUserLevelChannelMembers` |
| GET | `/chat/channels/{channelId}/members/groups` | List channel members (Groups) | `listChannelMembersGroups` |
| POST | `/chat/channels/{channelId}/members/groups` | Invite channel members (Groups) | `inviteChannelMembersGroups` |
| DELETE | `/chat/channels/{channelId}/members/groups/{groupId}` | Remove a member (group) | `removeAMemberGroup` |
| DELETE | `/chat/channels/{channelId}/members/me` | Leave a channel | `leaveChannel` |
| POST | `/chat/channels/{channelId}/members/me` | Join a channel | `joinChannel` |
| DELETE | `/chat/channels/{channelId}/members/{identifier}` | Remove a member | `removeAUserLevelChannelMember` |
| GET | `/chat/users/{userId}/channels` | List user's channels | `getChannels` |
| POST | `/chat/users/{userId}/channels` | Create a channel | `createChannel` |
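
Several templates in this table overlap: `/members/me` and `/members/groups` also fit `/members/{identifier}`, and `/chat/channels/events` also fits `/chat/channels/{channelId}`. The sketch here maps a concrete request path back to its template. The `match_template` helper is hypothetical, and trying templates with fewer placeholders first is an assumed heuristic, not a description of Zoom's router.

```python
import re
from typing import Optional

TEMPLATES = [
    "/chat/channels/{channelId}",
    "/chat/channels/events",
    "/chat/channels/{channelId}/members/{identifier}",
    "/chat/channels/{channelId}/members/me",
    "/chat/channels/{channelId}/members/groups",
]


def match_template(path: str, templates: list) -> Optional[str]:
    """Hypothetical helper: return the matching template with the fewest placeholders."""
    # Assumption: literal segments win, so try templates with fewer placeholders first.
    for template in sorted(templates, key=lambda t: t.count("{")):
        literals = re.split(r"\{\w+\}", template)
        # Each placeholder matches exactly one non-empty path segment.
        pattern = "[^/]+".join(re.escape(part) for part in literals)
        if re.fullmatch(pattern, path):
            return template
    return None


print(match_template("/chat/channels/abc123/members/me", TEMPLATES))
# /chat/channels/{channelId}/members/me
```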

### Chat Channels (Account-level)

| Method | Endpoint | Summary | Operation ID |
|--------|----------|---------|-------------|
| GET | `/chat/channels` | List account's public channels | `getAccountChannels` |
| POST | `/chat/channels/search` | Search user's or account's channels | `searchChannels` |
| GET | `/chat/channels/{channelId}/activities` | List channel activity logs | `listChannelActivityLogs` |
| GET | `/chat/channels/{channelId}/retention` | Get retention policy of a channel | `getChannelRetention` |
| PATCH | `/chat/channels/{channelId}/retention` | Update retention policy of a channel | `updateChannelRetention` |
| DELETE | `/chat/users/{userId}/channels` | Batch delete channels | `batchDeleteChannelsAccountLevel` |
| DELETE | `/chat/users/{userId}/channels/{channelId}` | Delete a channel | `deleteChannel` |
| GET | `/chat/users/{userId}/channels/{channelId}` | Get a channel | `getChannel` |
| PATCH | `/chat/users/{userId}/channels/{channelId}` | Update a channel | `updateChannel` |
| DELETE | `/chat/users/{userId}/channels/{channelId}/admins` | Batch demote channel administrators | `batchDemoteChannelAdministrators` |
| GET | `/chat/users/{userId}/channels/{channelId}/admins` | List channel administrators | `listChannelAdministrators` |
| POST | `/chat/users/{userId}/channels/{channelId}/admins` | Promote channel members to administrators | `promoteChannelMembersAsAdmin` |
| DELETE | `/chat/users/{userId}/channels/{channelId}/members` | Batch remove members from a user's channel | `batchRemoveUserChannelMembers` |
| GET | `/chat/users/{userId}/channels/{channelId}/members` | List channel members | `listChannelMembers` |
| POST | `/chat/users/{userId}/channels/{channelId}/members` | Invite channel members | `inviteChannelMembers` |
| DELETE | `/chat/users/{userId}/channels/{channelId}/members/{identifier}` | Remove a member | `removeAChannelMember` |
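
Listing channel members has both a user-level path (`listUserLevelChannelMembers`) and an account-level path (`listChannelMembers`). A minimal sketch of choosing between them and walking the result pages follows. The `next_page_token` parameter and the `members` response field are assumptions to verify on the operation page. The `members_path`, `iter_members`, and `fake_fetch` names are hypothetical.

```python
from typing import Callable, Iterator, Optional
from urllib.parse import quote


def members_path(channel_id: str, user_id: Optional[str] = None) -> str:
    """Hypothetical helper: use the account-level path when a user ID is given."""
    channel = quote(channel_id, safe="")
    if user_id is None:
        return f"/chat/channels/{channel}/members"
    user = quote(user_id, safe="")
    return f"/chat/users/{user}/channels/{channel}/members"


def iter_members(fetch: Callable[[str, dict], dict], path: str) -> Iterator[dict]:
    """Hypothetical helper: yield members page by page until no token is returned."""
    query = {}
    while True:
        page = fetch(path, query)
        # Assumption: results arrive under "members" with a "next_page_token" cursor.
        yield from page.get("members", [])
        token = page.get("next_page_token")
        if not token:
            return
        query = {"next_page_token": token}


def fake_fetch(path: str, query: dict) -> dict:
    """Stand-in for an HTTP GET that serves two canned pages."""
    if "next_page_token" not in query:
        return {"members": [{"id": "u1"}], "next_page_token": "p2"}
    return {"members": [{"id": "u2"}], "next_page_token": ""}


ids = [m["id"] for m in iter_members(fake_fetch, members_path("abc123", "owner1"))]
print(ids)  # ['u1', 'u2']
```

Passing `fetch` as a parameter keeps the paging logic independent of the HTTP client.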

### Chat Emoji

| Method | Endpoint | Summary | Operation ID |
|--------|----------|---------|-------------|
| GET | `/chat/emoji` | List custom emojis | `listCustomEmojis` |
| POST | `/chat/emoji/files` | Add a custom emoji | `addACustomEmoji` |
| DELETE | `/chat/emoji/{fileId}` | Delete a custom emoji | `DeleteCustomEmoji` |

### Chat Files

| Method | Endpoint | Summary | Operation ID |
|--------|----------|---------|-------------|
| DELETE | `/chat/files/{fileId}` | Delete a chat file | `deleteChatFile` |
| GET | `/chat/files/{fileId}` | Get file info | `getFileInfo` |
| POST | `/chat/users/{userId}/files` | Upload a chat file | `uploadAChatFile` |
| POST | `/chat/users/{userId}/messages/files` | Send a chat file | `sendChatFile` |

### Chat Messages

| Method | Endpoint | Summary | Operation ID |
|--------|----------|---------|-------------|
| PATCH | `/chat/channel/message/events` | Perform operations on the message of channel | `PerformMessageOfChannel` |
| GET | `/chat/channels/{channelId}/pinned` | List pinned history messages of channel | `listChannelPinnedMessages` |
| GET | `/chat/forwarded_message/{forwardId}` | Get a forwarded message | `getForwardedMessage` |
| GET | `/chat/messages/bookmarks` | List bookmarks | `fetchBookmarks` |
| PATCH | `/chat/messages/bookmarks` | Add or remove a bookmark | `addOrRemoveABookmark` |
| GET | `/chat/messages/schedule` | List scheduled messages | `listScheduledMessages` |
| DELETE | `/chat/messages/schedule/{draftId}` | Delete a scheduled message | `deleteScheduleMessage` |
| GET | `/chat/users/{userId}/messages` | List user's chat messages | `getChatMessages` |
| POST | `/chat/users/{userId}/messages` | Send a chat message | `sendaChatMessage` |
| DELETE | `/chat/users/{userId}/messages/{messageId}` | Delete a message | `deleteChatMessage` |
| GET | `/chat/users/{userId}/messages/{messageId}` | Get a message | `getChatMessage` |
| PUT | `/chat/users/{userId}/messages/{messageId}` | Update a message | `editMessage` |
| PATCH | `/chat/users/{userId}/messages/{messageId}/emoji_reactions` | React to a chat message | `reactMessage` |
| PATCH | `/chat/users/{userId}/messages/{messageId}/status` | Mark message read or unread | `markMessage` |
| GET | `/chat/users/{userId}/messages/{messageId}/thread` | Retrieve a thread | `retrieveThread` |
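
A minimal sketch of preparing a `sendaChatMessage` call. The body fields `message`, `to_channel`, and `to_contact`, the bearer-token header, and the use of `me` as `userId` are assumptions to confirm on the operation page. The `build_send_message` helper and the sample values are hypothetical. The code builds the request but does not send it.

```python
import json
from typing import Optional
from urllib.parse import quote
from urllib.request import Request

BASE_URL = "https://api.zoom.us/v2"


def build_send_message(
    token: str,
    user_id: str,
    text: str,
    to_channel: Optional[str] = None,
    to_contact: Optional[str] = None,
) -> Request:
    """Hypothetical helper: build a POST to /chat/users/{userId}/messages."""
    # Assumption: a message targets exactly one channel or one contact.
    if (to_channel is None) == (to_contact is None):
        raise ValueError("set exactly one of to_channel or to_contact")
    # Assumption: these body field names match the operation's request schema.
    body = {"message": text}
    if to_channel is not None:
        body["to_channel"] = to_channel
    else:
        body["to_contact"] = to_contact
    user = quote(user_id, safe="")
    return Request(
        f"{BASE_URL}/chat/users/{user}/messages",
        data=json.dumps(body).encode("utf-8"),
        method="POST",
        headers={"Authorization": f"Bearer {token}", "Content-Type": "application/json"},
    )


req = build_send_message("ACCESS_TOKEN", "me", "Hello", to_channel="abc123")
print(req.data.decode("utf-8"))  # {"message": "Hello", "to_channel": "abc123"}
```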

### Chat Migration

| Method | Endpoint | Summary | Operation ID |
|--------|----------|---------|-------------|
| POST | `/chat/migration/channels/{channelId}/members` | Migrate channel members | `MigrateChannelMembers` |
| POST | `/chat/migration/emoji_reactions` | Migrate chat message reactions | `MigrateChatMessageReactions` |
| GET | `/chat/migration/mappings/channels` | Get migrated Zoom channel IDs | `getMigrationChannelsMapping` |
| GET | `/chat/migration/mappings/users` | Get migrated Zoom user IDs | `getMigrationUsersMapping` |
| POST | `/chat/migration/messages` | Migrate chat messages | `MigrateChatMessages` |
| POST | `/chat/migration/users/{identifier}/channels` | Migrate a chat channel | `MigrateAChatChannel` |
| POST | `/chat/migration/users/{identifier}/events` | Migrate 1:1 conversation or channel operations | `Migrate1:1ConversationOrChannelOperations` |

### Chat Reminder

| Method | Endpoint | Summary | Operation ID |
|--------|----------|---------|-------------|
| DELETE | `/chat/messages/{messageId}/reminder` | Delete a reminder for a message | `deleteReminderForMessage` |
| POST | `/chat/messages/{messageId}/reminder` | Create a reminder message | `createReminderForMessage` |
| GET | `/chat/reminder` | List reminders | `listReminders` |

### Chat Sessions

| Method | Endpoint | Summary | Operation ID |
|--------|----------|---------|-------------|
| PATCH | `/chat/users/{userId}/events` | Star or unstar a channel or contact user | `starUnstarChannelContact` |
| GET | `/chat/users/{userId}/sessions` | List a user's chat sessions | `getChatSessions` |

### Contacts

| Method | Endpoint | Summary | Operation ID |
|--------|----------|---------|-------------|
| GET | `/chat/users/me/contacts` | List user's contacts | `getUserContacts` |
| GET | `/chat/users/me/contacts/{identifier}` | Get user's contact details | `getUserContact` |
| GET | `/contacts` | Search company contacts | `searchCompanyContacts` |

### IM Chat

| Method | Endpoint | Summary | Operation ID |
|--------|----------|---------|-------------|
| POST | `/im/users/me/chat/messages` | Send IM messages | `sendimmessages` |

### IM Groups

| Method | Endpoint | Summary | Operation ID |
|--------|----------|---------|-------------|
| GET | `/im/groups` | List IM directory groups | `imGroups` |
| POST | `/im/groups` | Create an IM directory group | `imGroupCreate` |
| DELETE | `/im/groups/{groupId}` | Delete an IM directory group | `imGroupDelete` |
| GET | `/im/groups/{groupId}` | Retrieve an IM directory group | `imGroup` |
| PATCH | `/im/groups/{groupId}` | Update an IM directory group | `imGroupUpdate` |
| GET | `/im/groups/{groupId}/members` | List IM directory group members | `imGroupMembers` |
| POST | `/im/groups/{groupId}/members` | Add IM directory group members | `imGroupMembersCreate` |
| DELETE | `/im/groups/{groupId}/members/{memberId}` | Delete IM directory group member | `imGroupMembersDelete` |

### Invitations

| Method | Endpoint | Summary | Operation ID |
|--------|----------|---------|-------------|
| POST | `/chat/users/{userId}/invitations` | Send new contact invitation | `sendNewContactInvitation` |

### Legal Hold

| Method | Endpoint | Summary | Operation ID |
|--------|----------|---------|-------------|
| GET | `/chat/legalhold/matters` | List legal hold matters | `listLegalHoldMatters` |
| POST | `/chat/legalhold/matters` | Add a legal hold matter | `addLegalHoldMatter` |
| DELETE | `/chat/legalhold/matters/{matterId}` | Delete legal hold matters | `deleteLegalHoldMatters` |
| PATCH | `/chat/legalhold/matters/{matterId}` | Update legal hold matter | `updateLegalHoldMatter` |
| GET | `/chat/legalhold/matters/{matterId}/files` | List legal hold files by given matter | `listLegalHoldFiles` |
| GET | `/chat/legalhold/matters/{matterId}/files/download` | Download legal hold files for given matter | `downloadLegalHoldFiles` |

### Reports

| Method | Endpoint | Summary | Operation ID |
|--------|----------|---------|-------------|
| GET | `/report/chat/sessions` | Get chat sessions reports | `reportChatSessions` |
| GET | `/report/chat/sessions/{sessionId}` | Get chat message reports | `reportChatMessages` |
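
The two report endpoints appear to chain: the first lists sessions, and each session ID feeds the second. A minimal sketch of that flow follows, with pagination left out. The `from` and `to` query parameters and the `sessions`, `id`, and `messages` response fields are assumptions to verify on the operation pages. The `messages_by_session` and `fake_fetch` names and the sample values are hypothetical.

```python
from typing import Callable
from urllib.parse import quote


def messages_by_session(fetch: Callable[[str, dict], dict], start: str, end: str) -> dict:
    """Hypothetical helper: map each session ID to its first page of reported messages."""
    # Assumption: both endpoints accept a "from"/"to" date range.
    window = {"from": start, "to": end}
    result = {}
    # Assumption: the session list arrives under "sessions", and each entry has an "id".
    for session in fetch("/report/chat/sessions", window).get("sessions", []):
        # Encode the ID so reserved characters stay inside one path segment.
        path = "/report/chat/sessions/" + quote(session["id"], safe="")
        result[session["id"]] = fetch(path, window).get("messages", [])
    return result


def fake_fetch(path: str, query: dict) -> dict:
    """Stand-in for an HTTP GET that serves canned responses."""
    canned = {
        "/report/chat/sessions": {"sessions": [{"id": "s/1"}]},
        "/report/chat/sessions/s%2F1": {"messages": [{"message": "hi"}]},
    }
    return canned[path]


report = messages_by_session(fake_fetch, "2024-01-01", "2024-01-31")
print(report)  # {'s/1': [{'message': 'hi'}]}
```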

### Shared Spaces

| Method | Endpoint | Summary | Operation ID |
|--------|----------|---------|-------------|
| GET | `/chat/spaces` | List shared spaces | `listSharedSpaces` |
| POST | `/chat/spaces` | Create a shared space | `createSpace` |
| DELETE | `/chat/spaces/{spaceId}` | Delete a shared space | `deleteSpace` |
| GET | `/chat/spaces/{spaceId}` | Get a shared space | `getASharedSpace` |
| PATCH | `/chat/spaces/{spaceId}` | Update shared space settings | `updateSharedSpaceSettings` |
| DELETE | `/chat/spaces/{spaceId}/admins` | Demote shared space administrators to members | `demoteSpaceAdmins` |
| POST | `/chat/spaces/{spaceId}/admins` | Promote shared space members to administrators | `promoteSpaceMembers` |
| GET | `/chat/spaces/{spaceId}/channels` | List shared space channels | `listSharedSpaceChannels` |
| PATCH | `/chat/spaces/{spaceId}/channels` | Move shared space channels | `updateSharedSpaceChannels` |
| DELETE | `/chat/spaces/{spaceId}/members` | Remove members from a shared space | `deleteSpaceMembers` |
| GET | `/chat/spaces/{spaceId}/members` | List shared space members | `listSharedSpaceMembers` |
| POST | `/chat/spaces/{spaceId}/members` | Add members to a shared space | `addSpaceMembers` |
| PATCH | `/chat/spaces/{spaceId}/owner` | Transfer shared space ownership | `transferSpaceOwner` |
