# Zoom Users API

Authoritative endpoint inventory for the Users product area, covering contact groups, divisions, groups, and users. This file mirrors the official Zoom API Hub OpenAPI document for that area.

## Canonical Source

- OpenAPI JSON: https://developers.zoom.us/api-hub/users/methods/endpoints.json
- Base URL: `https://api.zoom.us/v2`
- Authentication details: [authentication.md](authentication.md)
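
A request URL is the base URL followed by an expanded path template. The minimal sketch below builds such a request without sending it. The `build_request` helper, the `ACCESS_TOKEN` placeholder, and the user ID `abc123` are hypothetical, and the Bearer header is an assumption to confirm against [authentication.md](authentication.md).

```python
import re
from urllib.parse import quote
from urllib.request import Request

BASE_URL = "https://api.zoom.us/v2"


def build_request(method: str, template: str, token: str, **params: str) -> Request:
    """Hypothetical helper: expand a path template into an unsent request."""

    def fill(match: re.Match) -> str:
        # Encode each value as one path segment; a missing name raises KeyError.
        return quote(params[match.group(1)], safe="")

    path = re.sub(r"\{(\w+)\}", fill, template)
    # Assumption: the token is an OAuth access token sent as a Bearer credential.
    headers = {"Authorization": f"Bearer {token}"}
    return Request(BASE_URL + path, headers=headers, method=method)


# "ACCESS_TOKEN" and "abc123" are hypothetical placeholder values.
request = build_request("GET", "/users/{userId}", "ACCESS_TOKEN", userId="abc123")
print(request.get_method(), request.full_url)
# GET https://api.zoom.us/v2/users/abc123
```

The sketch concatenates strings on purpose: `urljoin` treats a leading `/` as an absolute path and would drop the `/v2` prefix.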

## Notes

- Endpoint methods and paths below are generated from the official Zoom API Hub `paths` object.
- Scopes are defined per operation and are often granular. Check the API Hub operation page for the exact scopes before implementing a call.
- Use this file for endpoint discovery and inventory. Use `../examples/` for orchestration patterns, not as the canonical source of path names.
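
One way to derive rows like the ones in this file is to walk the `paths` object, as in the sketch below. It assumes the document follows standard OpenAPI conventions and lists scopes under `security`; Zoom may expose them elsewhere, so the operation page remains the place to verify them. The `list_operations` helper, the sample spec, and its scheme and scope names are hypothetical.

```python
HTTP_METHODS = {"get", "put", "post", "delete", "patch", "options", "head", "trace"}


def list_operations(spec: dict) -> list:
    """Hypothetical helper: flatten an OpenAPI `paths` object into rows."""
    rows = []
    for path, item in spec["paths"].items():
        for method, operation in item.items():
            # Path items can also hold non-operation keys such as `parameters`.
            if method not in HTTP_METHODS:
                continue
            # Assumption: scopes appear in standard `security` requirements,
            # falling back to the document-level value.
            requirements = operation.get("security", spec.get("security", []))
            scopes = sorted(
                {scope for req in requirements for names in req.values() for scope in names}
            )
            rows.append(
                {
                    "method": method.upper(),
                    "path": path,
                    "summary": operation.get("summary", ""),
                    "operation_id": operation.get("operationId", ""),
                    "scopes": scopes,
                }
            )
    return rows


# Hypothetical sample; "example_oauth" and "example:scope" are not real Zoom names.
sample_spec = {
    "paths": {
        "/users": {
            "parameters": [],
            "get": {
                "summary": "List users",
                "operationId": "users",
                "security": [{"example_oauth": ["example:scope"]}],
            },
        }
    }
}
rows = list_operations(sample_spec)
print(rows[0]["method"], rows[0]["path"], rows[0]["scopes"])
# GET /users ['example:scope']
```

Entries in a `security` list are alternatives, so the flattened `scopes` value is a list of candidates rather than a set the app must hold in full.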

## Coverage

| Metric | Value |
|--------|-------|
| Endpoint operations | 71 |
| Path templates | 41 |
| Tags | 4 |

## Tag Index

| Tag | Operations |
|-----|------------|
| Contact Groups | 8 |
| Divisions | 7 |
| Groups | 21 |
| Users | 35 |
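
The per-tag counts sum to the operation total: 8 + 7 + 21 + 35 = 71. A rough way to detect when this inventory has drifted from the OpenAPI document is to recount operations per tag, as sketched below. The `tag_drift` helper and the sample spec are hypothetical, and the sketch assumes operations carry standard OpenAPI `tags` matching the names in the table.

```python
from collections import Counter

HTTP_METHODS = {"get", "put", "post", "delete", "patch", "options", "head", "trace"}
DOCUMENTED = {"Contact Groups": 8, "Divisions": 7, "Groups": 21, "Users": 35}


def tag_drift(spec: dict) -> dict:
    """Hypothetical helper: return (spec count - documented count) per differing tag."""
    # Assumption: each operation lists its tag names under `tags`.
    counts = Counter(
        tag
        for item in spec["paths"].values()
        for method, operation in item.items()
        if method in HTTP_METHODS
        for tag in operation.get("tags", [])
    )
    # Include tags seen on either side so added and removed tags both show up.
    all_tags = DOCUMENTED.keys() | counts.keys()
    return {
        tag: counts[tag] - DOCUMENTED.get(tag, 0)
        for tag in sorted(all_tags)
        if counts[tag] != DOCUMENTED.get(tag, 0)
    }


# Hypothetical sample containing a single operation.
sample_spec = {"paths": {"/divisions": {"get": {"tags": ["Divisions"]}}}}
print(tag_drift(sample_spec))
# {'Contact Groups': -8, 'Divisions': -6, 'Groups': -21, 'Users': -35}
```

An empty result means the counts match; it does not prove that the individual paths are unchanged.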

## Endpoints by Tag

### Contact Groups

| Method | Endpoint | Summary | Operation ID |
|--------|----------|---------|-------------|
| GET | `/contacts/groups` | List contact groups | `contactGroups` |
| POST | `/contacts/groups` | Create a contact group | `contactGroupCreate` |
| DELETE | `/contacts/groups/{groupId}` | Delete a contact group | `contactGroupDelete` |
| GET | `/contacts/groups/{groupId}` | Get a contact group | `contactGroup` |
| PATCH | `/contacts/groups/{groupId}` | Update a contact group | `contactGroupUpdate` |
| DELETE | `/contacts/groups/{groupId}/members` | Remove members in a contact group | `contactGroupMemberRemove` |
| GET | `/contacts/groups/{groupId}/members` | List contact group members | `contactGroupMembers` |
| POST | `/contacts/groups/{groupId}/members` | Add contact group members | `contactGroupMemberAdd` |

### Divisions

| Method | Endpoint | Summary | Operation ID |
|--------|----------|---------|-------------|
| GET | `/divisions` | List divisions | `listDivisions` |
| POST | `/divisions` | Create a division | `Createadivision` |
| DELETE | `/divisions/{divisionId}` | Delete a division | `Deletedivision` |
| GET | `/divisions/{divisionId}` | Get a division | `Getdivision` |
| PATCH | `/divisions/{divisionId}` | Update a division | `Updateadivision` |
| GET | `/divisions/{divisionId}/users` | List division members | `listDivisionMembers` |
| POST | `/divisions/{divisionId}/users` | Assign a division | `assigndivisionMember` |
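
Operation IDs in this tag mix casing styles (`listDivisions`, `Createadivision`), so they are easy to mistype. A small sketch that resolves them by exact match and hints at casing mistakes might look like this; the IDs, methods, and paths come from the table, while the `resolve` helper is hypothetical.

```python
DIVISION_OPERATIONS = {
    "listDivisions": ("GET", "/divisions"),
    "Createadivision": ("POST", "/divisions"),
    "Deletedivision": ("DELETE", "/divisions/{divisionId}"),
    "Getdivision": ("GET", "/divisions/{divisionId}"),
    "Updateadivision": ("PATCH", "/divisions/{divisionId}"),
    "listDivisionMembers": ("GET", "/divisions/{divisionId}/users"),
    "assigndivisionMember": ("POST", "/divisions/{divisionId}/users"),
}


def resolve(operation_id: str) -> tuple:
    """Hypothetical helper: map an exact operation ID to (method, path template)."""
    if operation_id in DIVISION_OPERATIONS:
        return DIVISION_OPERATIONS[operation_id]
    # Report IDs that differ only by case instead of accepting them silently.
    hints = [name for name in DIVISION_OPERATIONS if name.lower() == operation_id.lower()]
    raise ValueError(f"unknown operation ID {operation_id!r}; case-insensitive matches: {hints}")


print(resolve("Createadivision"))  # ('POST', '/divisions')
```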

### Groups

| Method | Endpoint | Summary | Operation ID |
|--------|----------|---------|-------------|
| GET | `/groups` | List groups | `groups` |
| POST | `/groups` | Create a group | `groupCreate` |
| DELETE | `/groups/{groupId}` | Delete a group | `groupDelete` |
| GET | `/groups/{groupId}` | Get a group | `group` |
| PATCH | `/groups/{groupId}` | Update a group | `groupUpdate` |
| GET | `/groups/{groupId}/admins` | List group admins | `groupAdmins` |
| POST | `/groups/{groupId}/admins` | Add group admins | `groupAdminsCreate` |
| DELETE | `/groups/{groupId}/admins/{userId}` | Delete a group admin | `groupAdminsDelete` |
| GET | `/groups/{groupId}/channels` | List group channels | `groupChannels` |
| GET | `/groups/{groupId}/lock_settings` | Get locked settings | `getGroupLockSettings` |
| PATCH | `/groups/{groupId}/lock_settings` | Update locked settings | `groupLockedSettings` |
| GET | `/groups/{groupId}/members` | List group members | `groupMembers` |
| POST | `/groups/{groupId}/members` | Add group members | `groupMembersCreate` |
| DELETE | `/groups/{groupId}/members/{memberId}` | Delete a group member | `groupMembersDelete` |
| PATCH | `/groups/{groupId}/members/{memberId}` | Update a group member | `updateAGroupMember` |
| GET | `/groups/{groupId}/settings` | Get a group's settings | `getGroupSettings` |
| PATCH | `/groups/{groupId}/settings` | Update a group's settings | `updateGroupSettings` |
| GET | `/groups/{groupId}/settings/registration` | Get a group's webinar registration settings | `groupSettingsRegistration` |
| PATCH | `/groups/{groupId}/settings/registration` | Update a group's webinar registration settings | `groupSettingsRegistrationUpdate` |
| DELETE | `/groups/{groupId}/settings/virtual_backgrounds` | Delete Virtual Background files | `delGroupVB` |
| POST | `/groups/{groupId}/settings/virtual_backgrounds` | Upload Virtual Background files | `uploadGroupVB` |
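
List operations such as `groupMembers` may return results across several pages. The sketch below follows a page token until none is returned. It assumes token-based pagination with `page_size`, `next_page_token`, and a `members` array, all of which should be confirmed on the operation page; `iter_group_members`, `fetch_json`, and the sample pages are hypothetical.

```python
from collections.abc import Callable, Iterator
from urllib.parse import quote, urlencode

BASE_URL = "https://api.zoom.us/v2"


def iter_group_members(
    group_id: str, fetch_json: Callable[[str], dict], page_size: int = 30
) -> Iterator[dict]:
    """Hypothetical helper: yield members from every page of the listing."""
    url = f"{BASE_URL}/groups/{quote(group_id, safe='')}/members"
    token = ""
    while True:
        # Assumption: `page_size` and `next_page_token` are the paging parameters.
        query = {"page_size": str(page_size)}
        if token:
            query["next_page_token"] = token
        page = fetch_json(f"{url}?{urlencode(query)}")
        # Assumption: results arrive under `members`.
        yield from page.get("members", [])
        token = page.get("next_page_token", "")
        if not token:  # A missing or empty token marks the last page.
            return


# Hypothetical canned responses standing in for authenticated HTTP calls.
pages = iter(
    [
        {"members": [{"id": "u1"}], "next_page_token": "t1"},
        {"members": [{"id": "u2"}], "next_page_token": ""},
    ]
)
members = list(iter_group_members("g1", lambda url: next(pages)))
print([member["id"] for member in members])  # ['u1', 'u2']
```

Passing `fetch_json` in keeps authentication and retries outside the paging loop and lets the loop be exercised without network access.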

### Users

| Method | Endpoint | Summary | Operation ID |
|--------|----------|---------|-------------|
| GET | `/users` | List users | `users` |
| POST | `/users` | Create users | `userCreate` |
| GET | `/users/email` | Check a user email | `userEmail` |
| POST | `/users/features` | Bulk update features for users | `bulkUpdateFeature` |
| GET | `/users/me/zak` | Get the user's ZAK | `userZak` |
| GET | `/users/summary` | Get user summary | `userSummary` |
| GET | `/users/vanity_name` | Check a user's PM (personal meeting) room | `userVanityName` |
| DELETE | `/users/{userId}` | Delete a user | `userDelete` |
| GET | `/users/{userId}` | Get a user | `user` |
| PATCH | `/users/{userId}` | Update a user | `userUpdate` |
| DELETE | `/users/{userId}/assistants` | Delete user assistants | `userAssistantsDelete` |
| GET | `/users/{userId}/assistants` | List user assistants | `userAssistants` |
| POST | `/users/{userId}/assistants` | Add assistants | `userAssistantCreate` |
| DELETE | `/users/{userId}/assistants/{assistantId}` | Delete a user assistant | `userAssistantDelete` |
| GET | `/users/{userId}/collaboration_devices` | List a user's collaboration devices | `listCollaborationDevices` |
| GET | `/users/{userId}/collaboration_devices/{collaborationDeviceId}` | Get collaboration device detail | `getCollaborationDevice` |
| PUT | `/users/{userId}/email` | Update a user's email | `userEmailUpdate` |
| GET | `/users/{userId}/meeting_summary_templates` | Get meeting summary templates | `Getmeetingsummarytemplates` |
| GET | `/users/{userId}/meeting_templates/{meetingTemplateId}` | Get meeting template detail | `getUserMeetingTemplates` |
| PUT | `/users/{userId}/password` | Update a user's password | `userPassword` |
| GET | `/users/{userId}/permissions` | Get user permissions | `userPermission` |
| DELETE | `/users/{userId}/picture` | Delete a user's profile picture | `userPictureDelete` |
| POST | `/users/{userId}/picture` | Upload a user's profile picture | `userPicture` |
| GET | `/users/{userId}/presence_status` | Get a user presence status | `getUserPresenceStatus` |
| PUT | `/users/{userId}/presence_status` | Update a user's presence status | `updatePresenceStatus` |
| DELETE | `/users/{userId}/schedulers` | Delete user schedulers | `userSchedulersDelete` |
| GET | `/users/{userId}/schedulers` | List user schedulers | `userSchedulers` |
| DELETE | `/users/{userId}/schedulers/{schedulerId}` | Delete a scheduler | `userSchedulerDelete` |
| GET | `/users/{userId}/settings` | Get user settings | `userSettings` |
| PATCH | `/users/{userId}/settings` | Update user settings | `userSettingsUpdate` |
| DELETE | `/users/{userId}/settings/virtual_backgrounds` | Delete Virtual Background files | `delUserVB` |
| POST | `/users/{userId}/settings/virtual_backgrounds` | Upload Virtual Background files | `uploadVBuser` |
| PUT | `/users/{userId}/status` | Update user status | `userStatus` |
| DELETE | `/users/{userId}/token` | Revoke a user's SSO token | `userSSOTokenDelete` |
| GET | `/users/{userId}/token` | Get a user's token | `userToken` |
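
Literal paths such as `/users/email` and `/users/summary` also fit the `/users/{userId}` template. When mapping a concrete URL back to its template (for logging or mocking, say), one approach is to try templates with fewer placeholders first, consistent with the OpenAPI rule that concrete paths match before templated ones. The sketch below uses a subset of the table; `match_template` and the ID `abc123` are hypothetical.

```python
import re
from typing import Optional

# A subset of the path templates listed in the Users table.
TEMPLATES = [
    "/users/{userId}",
    "/users/{userId}/token",
    "/users/email",
    "/users/features",
    "/users/me/zak",
    "/users/summary",
    "/users/vanity_name",
]


def match_template(path: str) -> Optional[str]:
    """Hypothetical helper: return the most literal template matching `path`."""
    # Templates with fewer placeholders are tried first.
    for template in sorted(TEMPLATES, key=lambda t: t.count("{")):
        # A placeholder matches exactly one non-empty path segment.
        pattern = "/".join(
            "[^/]+" if segment.startswith("{") else re.escape(segment)
            for segment in template.split("/")
        )
        if re.fullmatch(pattern, path):
            return template
    return None


print(match_template("/users/email"))   # /users/email
print(match_template("/users/abc123"))  # /users/{userId}
```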
