# Zoom Video Management API

Authoritative endpoint inventory for Video Management. This file mirrors the official Zoom API Hub OpenAPI document for this product area.

## Canonical Source

- OpenAPI JSON: https://developers.zoom.us/api-hub/video-management/methods/endpoints.json
- Base URL: `https://api.zoom.us/v2`
- Authentication details: [authentication.md](authentication.md)
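
A minimal sketch of how the base URL combines with a path template. It assumes an OAuth access token sent as a `Bearer` header and JSON request bodies (confirm both in [authentication.md](authentication.md) and the operation page). `build_request` is a hypothetical helper; it builds the request without sending it.

```python
import json
from urllib.parse import quote
from urllib.request import Request

BASE_URL = "https://api.zoom.us/v2"


def build_request(method, template, token, body=None, **path_params):
    """Hypothetical helper: expand a path template and attach headers."""
    # Percent-encode each ID so a "/" inside it cannot change the route.
    encoded = {key: quote(str(value), safe="") for key, value in path_params.items()}
    url = BASE_URL + template.format(**encoded)
    # Assumption: the access token is sent as a Bearer token.
    headers = {"Authorization": f"Bearer {token}"}
    data = None
    if body is not None:
        # Assumption: the operation accepts a JSON body.
        data = json.dumps(body).encode("utf-8")
        headers["Content-Type"] = "application/json"
    return Request(url, data=data, headers=headers, method=method)


# "ACCESS_TOKEN" and "a/b" are placeholder values.
req = build_request(
    "GET", "/video_management/channels/{channelId}", "ACCESS_TOKEN", channelId="a/b"
)
print(req.get_method(), req.full_url)
# GET https://api.zoom.us/v2/video_management/channels/a%2Fb
```

Pass the result to `urllib.request.urlopen` to send it.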

## Notes

- Endpoint methods and paths below are generated from the official Zoom API Hub `paths` object.
- Scopes are defined per operation and often use granular names. Check the operation's API Hub page for the exact scopes before implementing a call.
- Use this file for endpoint discovery and inventory. Use `../examples/` for orchestration patterns, not as the canonical source of path names.
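
The scope check can be partly scripted against the OpenAPI JSON. This sketch assumes the document records scopes in the standard OpenAPI `security` field, which may not hold for every operation. `scopes_for`, the scheme name `oauth`, and the scope `example:read` are hypothetical placeholders, not Zoom values.

```python
HTTP_METHODS = {"get", "put", "post", "delete", "options", "head", "patch", "trace"}


def scopes_for(spec, operation_id):
    """Hypothetical helper: list every scope mentioned for one operation."""
    for item in spec["paths"].values():
        for method, operation in item.items():
            # Skip path-level keys such as "parameters" and other operations.
            if method not in HTTP_METHODS or operation.get("operationId") != operation_id:
                continue
            # Assumption: scopes live in `security`. An operation-level entry
            # overrides the document-level default.
            requirements = operation.get("security", spec.get("security", []))
            return sorted(
                {scope for req in requirements for names in req.values() for scope in names}
            )
    raise KeyError(operation_id)


# Placeholder spec fragment; the scheme and scope names are made up.
sample_spec = {
    "paths": {
        "/video_management/channels": {
            "parameters": [],
            "get": {
                "operationId": "listVideoChannels",
                "security": [{"oauth": ["example:read"]}],
            },
        }
    }
}
print(scopes_for(sample_spec, "listVideoChannels"))  # ['example:read']
```

Entries in a `security` list are alternatives, so the flattened result is a list of candidates to verify rather than a set that must all be granted.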

## Coverage

| Metric | Value |
|--------|-------|
| Endpoint operations | 25 |
| Path templates | 11 |
| Tags | 5 |

## Tag Index

| Tag | Operations |
|-----|------------|
| Channels | 6 |
| files | 1 |
| Permissions | 4 |
| Playlists | 7 |
| Videos | 7 |
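
The per-tag counts sum to the 25 operations listed under Coverage (6 + 1 + 4 + 7 + 7). A minimal sketch for recomputing these figures from the OpenAPI JSON, assuming standard `paths` and `tags` fields; `coverage` is a hypothetical helper and the sample holds only three of the operations.

```python
from collections import Counter

HTTP_METHODS = {"get", "put", "post", "delete", "options", "head", "patch", "trace"}


def coverage(spec):
    """Hypothetical helper: count operations, path templates, and operations per tag."""
    per_tag = Counter()
    operations = 0
    for item in spec["paths"].values():
        for method, operation in item.items():
            if method in HTTP_METHODS:  # ignore path-level keys such as "parameters"
                operations += 1
                # Assumption: tags are in the standard OpenAPI `tags` list.
                per_tag.update(operation.get("tags", []))
    return {"operations": operations, "paths": len(spec["paths"]), "tags": dict(per_tag)}


# Small fragment for illustration, not the full document.
sample_spec = {
    "paths": {
        "/video_management/channels": {
            "get": {"tags": ["Channels"]},
            "post": {"tags": ["Channels"]},
        },
        "/video_management/files": {"post": {"tags": ["files"]}},
    }
}
print(coverage(sample_spec))
# {'operations': 3, 'paths': 2, 'tags': {'Channels': 2, 'files': 1}}
```

If a run against the live JSON disagrees with the tables, this inventory is likely out of date.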

## Endpoints by Tag

### Channels

| Method | Endpoint | Summary | Operation ID |
|--------|----------|---------|-------------|
| GET | `/video_management/channels` | List channels | `listVideoChannels` |
| POST | `/video_management/channels` | Create a channel | `createChannel` |
| DELETE | `/video_management/channels/{channelId}` | Delete channel | `DeleteChannel` |
| GET | `/video_management/channels/{channelId}` | Get channel details | `getChannelDetail` |
| PATCH | `/video_management/channels/{channelId}` | Update channel | `UpdateVideoChannel` |
| PATCH | `/video_management/channels/{channelId}/actions` | Channel actions | `channelActions` |
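
`UpdateVideoChannel` and `channelActions` both use PATCH and differ only by path, so keying calls by operation ID can prevent mix-ups. A minimal sketch: the methods and paths come from the table, while `CHANNEL_OPS`, `resolve`, and the ID `ch1` are hypothetical.

```python
from urllib.parse import quote

BASE_URL = "https://api.zoom.us/v2"

# Hypothetical lookup table: operation ID -> (HTTP method, path template).
CHANNEL_OPS = {
    "listVideoChannels": ("GET", "/video_management/channels"),
    "createChannel": ("POST", "/video_management/channels"),
    "DeleteChannel": ("DELETE", "/video_management/channels/{channelId}"),
    "getChannelDetail": ("GET", "/video_management/channels/{channelId}"),
    "UpdateVideoChannel": ("PATCH", "/video_management/channels/{channelId}"),
    "channelActions": ("PATCH", "/video_management/channels/{channelId}/actions"),
}


def resolve(operation_id, channel_id=None):
    """Hypothetical helper: return the (method, URL) pair for a channel operation."""
    method, path = CHANNEL_OPS[operation_id]
    if "{channelId}" in path:
        if channel_id is None:
            raise ValueError(f"{operation_id} requires a channel ID")
        path = path.replace("{channelId}", quote(channel_id, safe=""))
    return method, BASE_URL + path


print(resolve("channelActions", "ch1"))  # "ch1" is a placeholder ID
# ('PATCH', 'https://api.zoom.us/v2/video_management/channels/ch1/actions')
```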

### files

| Method | Endpoint | Summary | Operation ID |
|--------|----------|---------|-------------|
| POST | `/video_management/files` | Upload file for video management | `uploadVODtFile` |

### Permissions

| Method | Endpoint | Summary | Operation ID |
|--------|----------|---------|-------------|
| DELETE | `/video_management/channels/{channelId}/permissions` | Delete channel permissions | `DeleteChannelPermissions` |
| GET | `/video_management/channels/{channelId}/permissions` | List channel permissions | `listChannelPermissions` |
| PATCH | `/video_management/channels/{channelId}/permissions` | Update channel permissions | `updateChannelPermissions` |
| POST | `/video_management/channels/{channelId}/permissions` | Create channel permissions | `createChannelPermissions` |

### Playlists

| Method | Endpoint | Summary | Operation ID |
|--------|----------|---------|-------------|
| DELETE | `/video_management/channels/{channelId}/playlists` | Delete channel playlists | `DeleteChannelPlaylists` |
| GET | `/video_management/channels/{channelId}/playlists` | List channel playlists | `ListChannelPlaylists` |
| POST | `/video_management/channels/{channelId}/playlists` | Add channel playlists | `AddChannelPlaylists` |
| GET | `/video_management/playlists` | List playlists | `ListPlaylists` |
| POST | `/video_management/playlists` | Create a playlist | `createPlaylist` |
| DELETE | `/video_management/playlists/{playlistId}` | Delete playlist | `DeletePlaylist` |
| PATCH | `/video_management/playlists/{playlistId}` | Update playlist | `UpdatePlaylist` |

### Videos

| Method | Endpoint | Summary | Operation ID |
|--------|----------|---------|-------------|
| DELETE | `/video_management/channels/{channelId}/videos` | Delete channel videos | `DeleteChannelVideos` |
| GET | `/video_management/channels/{channelId}/videos` | List channel videos | `ListChannelVideos` |
| POST | `/video_management/channels/{channelId}/videos` | Add channel videos | `AddChannelVideos` |
| DELETE | `/video_management/playlists/{playlistId}/videos` | Delete playlist videos | `DeletePlaylistVideos` |
| GET | `/video_management/playlists/{playlistId}/videos` | List playlist videos | `ListPlaylistVideos` |
| POST | `/video_management/playlists/{playlistId}/videos` | Add playlist videos | `AddPlaylistVideos` |
| GET | `/video_management/videos` | List all videos | `ListAllVideos` |
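
Videos can be listed at three levels: by channel, by playlist, or across all videos. A minimal sketch that picks the path and walks the pages, using token pagination through `next_page_token` and yielding each response page. `list_videos` and the `fetch` callable are hypothetical.

```python
from urllib.parse import quote, urlencode


def list_videos(fetch, channel_id=None, playlist_id=None):
    """Hypothetical helper: `fetch(path)` performs a GET and returns parsed JSON."""
    if channel_id and playlist_id:
        raise ValueError("pass a channel ID or a playlist ID, not both")
    if channel_id:  # ListChannelVideos
        path = f"/video_management/channels/{quote(channel_id, safe='')}/videos"
    elif playlist_id:  # ListPlaylistVideos
        path = f"/video_management/playlists/{quote(playlist_id, safe='')}/videos"
    else:  # ListAllVideos
        path = "/video_management/videos"

    token = None
    while True:
        # Pagination uses `next_page_token`.
        query = f"?{urlencode({'next_page_token': token})}" if token else ""
        page = fetch(path + query)
        yield page
        token = page.get("next_page_token")
        if not token:  # an empty or missing token marks the last page
            return


# Canned responses keyed by path, standing in for real HTTP calls.
pages = {
    "/video_management/videos": {"next_page_token": "p2"},
    "/video_management/videos?next_page_token=p2": {"next_page_token": ""},
}
print(len(list(list_videos(pages.__getitem__))))  # 2
```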
