# Zoom Video SDK API

Authoritative endpoint inventory for the Zoom Video SDK REST API. This file mirrors the official Zoom API Hub OpenAPI document for this product area.

## Canonical Source

- OpenAPI JSON: https://developers.zoom.us/api-hub/video-sdk/methods/endpoints.json
- Base URL: `https://api.zoom.us/v2`
- Authentication details: [authentication.md](authentication.md)
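
Every path in this file is relative to the base URL. The following is a minimal sketch of how the two might be combined into a request, using only the standard library. The helper name `build_request` and the `YOUR_TOKEN` placeholder are hypothetical, and the `Authorization: Bearer` header is an assumption, so confirm the token type and header format in [authentication.md](authentication.md).

```python
import json
from urllib.parse import urlencode
from urllib.request import Request

BASE_URL = "https://api.zoom.us/v2"


def build_request(method, path, token, query=None, body=None):
    """Hypothetical helper: build (but do not send) a request for a listed path."""
    url = BASE_URL + path
    if query:
        url += "?" + urlencode(query)

    # Assumption: the API accepts a bearer token; see authentication.md.
    headers = {"Authorization": f"Bearer {token}"}

    data = None
    if body is not None:
        # Assumption: request bodies are JSON.
        headers["Content-Type"] = "application/json"
        data = json.dumps(body).encode("utf-8")

    return Request(url, data=data, headers=headers, method=method)


req = build_request("GET", "/videosdk/sessions", "YOUR_TOKEN")
print(req.get_method(), req.full_url)
# GET https://api.zoom.us/v2/videosdk/sessions
```

The sketch concatenates strings instead of calling `urllib.parse.urljoin`, because `urljoin` treats a leading `/` as an absolute path and would drop the `/v2` prefix.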

## Notes

- Endpoint methods and paths below are generated from the official Zoom API Hub `paths` object.
- Scopes are defined per operation and are often granular. Check the operation's API Hub page for the exact scopes before implementing a call.
- Use this file for endpoint discovery and inventory. Use `../examples/` for orchestration patterns, not as the canonical source of path names.
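
As an illustration of how table rows can be derived from an OpenAPI `paths` object, here is a minimal sketch. It is not necessarily the generator used for this file. It assumes the JSON follows the standard OpenAPI layout (`tags`, `summary`, and `operationId` on each operation) and that rows sort by path and then by method, which matches the order of the tables here. The helper `rows_by_tag` and the trimmed `sample_spec` are hypothetical.

```python
from collections import defaultdict

# Path items may also hold non-operation keys such as "parameters".
HTTP_METHODS = {"get", "put", "post", "delete", "options", "head", "patch", "trace"}


def rows_by_tag(spec):
    """Hypothetical helper: render markdown table rows grouped by tag."""
    groups = defaultdict(list)
    for path, item in spec["paths"].items():
        for method, op in item.items():
            if method not in HTTP_METHODS:
                continue
            for tag in op.get("tags", ["Untagged"]):
                groups[tag].append(
                    (path, method.upper(), op.get("summary", ""), op.get("operationId", ""))
                )
    # Assumption: rows are ordered by path, then by method.
    return {
        tag: [f"| {m} | `{p}` | {s} | `{o}` |" for p, m, s, o in sorted(ops)]
        for tag, ops in sorted(groups.items())
    }


# Hypothetical, trimmed stand-in for the downloaded endpoints.json.
sample_spec = {
    "paths": {
        "/videosdk/sessions": {
            "post": {"tags": ["Sessions"], "summary": "Create a session",
                     "operationId": "Createasession"},
            "get": {"tags": ["Sessions"], "summary": "List sessions",
                    "operationId": "sessions"},
        }
    }
}

for row in rows_by_tag(sample_spec)["Sessions"]:
    print(row)
# | GET | `/videosdk/sessions` | List sessions | `sessions` |
# | POST | `/videosdk/sessions` | Create a session | `Createasession` |
```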

## Coverage

| Metric | Value |
|--------|-------|
| Endpoint operations | 38 |
| Path templates | 28 |
| Tags | 4 |

## Tag Index

| Tag | Operations |
|-----|------------|
| Byos Storage | 6 |
| Cloud Recording | 6 |
| Sessions | 21 |
| Video SDK Reports | 5 |
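
The per-tag counts sum to the operation total (6 + 6 + 21 + 5 = 38), and the same numbers can serve as a staleness check against a freshly downloaded OpenAPI document. This is a minimal sketch, assuming a standard OpenAPI `paths` object whose tag names match the table above. The helper names `coverage` and `drift` are hypothetical.

```python
from collections import Counter

HTTP_METHODS = {"get", "put", "post", "delete", "options", "head", "patch", "trace"}

# Values copied from the Coverage and Tag Index tables.
EXPECTED_TOTALS = {"Endpoint operations": 38, "Path templates": 28, "Tags": 4}
EXPECTED_TAGS = {
    "Byos Storage": 6,
    "Cloud Recording": 6,
    "Sessions": 21,
    "Video SDK Reports": 5,
}


def coverage(spec):
    """Hypothetical helper: count operations, paths, tags, and operations per tag."""
    operations = [
        op
        for item in spec["paths"].values()
        for method, op in item.items()
        if method in HTTP_METHODS
    ]
    per_tag = Counter(tag for op in operations for tag in op.get("tags", []))
    totals = {
        "Endpoint operations": len(operations),
        "Path templates": len(spec["paths"]),
        "Tags": len(per_tag),
    }
    return {**totals, **per_tag}


def drift(spec):
    """Hypothetical helper: map each mismatched metric to (expected, actual)."""
    expected = {**EXPECTED_TOTALS, **EXPECTED_TAGS}
    actual = coverage(spec)
    return {
        key: (expected.get(key, 0), actual.get(key, 0))
        for key in expected.keys() | actual.keys()
        if expected.get(key, 0) != actual.get(key, 0)
    }


print(sum(EXPECTED_TAGS.values()))  # 38
```

An empty result from `drift` only means the counts agree. A renamed path or operation ID would still need a row-by-row comparison.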

## Endpoints by Tag

### Byos Storage

| Method | Endpoint | Summary | Operation ID |
|--------|----------|---------|-------------|
| PATCH | `/videosdk/settings/storage` | Update Bring Your Own Storage settings | `byosStorageSwitchPatch` |
| GET | `/videosdk/settings/storage/location` | List storage location | `byosStorageGet` |
| POST | `/videosdk/settings/storage/location` | Add storage location | `byosStoragePost` |
| DELETE | `/videosdk/settings/storage/location/{storageLocationId}` | Delete storage location detail | `byosStorageDetailDelete` |
| GET | `/videosdk/settings/storage/location/{storageLocationId}` | Storage location detail | `byosStorageDetailGet` |
| PATCH | `/videosdk/settings/storage/location/{storageLocationId}` | Change storage location detail | `byosStorageDetailPatch` |
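
Several of these operations share one path template and differ only by method, so looking them up by operation ID avoids pairing the wrong method with a path. The sketch below copies the table into a dictionary and fills in path parameters. The `resolve` helper and the `loc123` ID are hypothetical, and percent-encoding each parameter once is an assumption.

```python
from urllib.parse import quote

BASE_URL = "https://api.zoom.us/v2"
LOCATION = "/videosdk/settings/storage/location"

# Operation ID -> (method, path template), copied from the table above.
BYOS_OPERATIONS = {
    "byosStorageSwitchPatch": ("PATCH", "/videosdk/settings/storage"),
    "byosStorageGet": ("GET", LOCATION),
    "byosStoragePost": ("POST", LOCATION),
    "byosStorageDetailDelete": ("DELETE", LOCATION + "/{storageLocationId}"),
    "byosStorageDetailGet": ("GET", LOCATION + "/{storageLocationId}"),
    "byosStorageDetailPatch": ("PATCH", LOCATION + "/{storageLocationId}"),
}


def resolve(operation_id, **path_params):
    """Hypothetical helper: return (method, url) for an operation ID."""
    method, template = BYOS_OPERATIONS[operation_id]
    # Assumption: each parameter is percent-encoded once as a single path segment.
    encoded = {name: quote(str(value), safe="") for name, value in path_params.items()}
    # str.format raises KeyError if a required path parameter is missing.
    return method, BASE_URL + template.format(**encoded)


print(*resolve("byosStorageDetailGet", storageLocationId="loc123"))
# GET https://api.zoom.us/v2/videosdk/settings/storage/location/loc123
```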

### Cloud Recording

| Method | Endpoint | Summary | Operation ID |
|--------|----------|---------|-------------|
| GET | `/videosdk/recordings` | List recordings of an account | `recordingsList` |
| DELETE | `/videosdk/sessions/{sessionId}/recordings` | Delete session's recordings | `recordingDelete` |
| GET | `/videosdk/sessions/{sessionId}/recordings` | List session's recordings | `recordingGet` |
| PUT | `/videosdk/sessions/{sessionId}/recordings/status` | Recover session's recordings | `recordingStatusUpdate` |
| DELETE | `/videosdk/sessions/{sessionId}/recordings/{recordingId}` | Delete session's recording file | `recordingDeleteOne` |
| PUT | `/videosdk/sessions/{sessionId}/recordings/{recordingId}/status` | Recover a single recording | `recordingStatusUpdateOne` |
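
The delete and recover operations each come in two forms: one covers every recording in a session, and the other targets a single file through `recordingId`. A minimal sketch of choosing between them follows. The helpers `encode_id` and `recording_call` and the sample IDs are hypothetical. UUIDs that begin with `/` or contain `//` must be double URL-encoded.

```python
from urllib.parse import quote

BASE_URL = "https://api.zoom.us/v2"


def encode_id(value):
    # UUIDs that begin with "/" or contain "//" are encoded twice; safe="" also escapes "/".
    if value.startswith("/") or "//" in value:
        return quote(quote(value, safe=""), safe="")
    return quote(value, safe="")


def recording_call(action, session_id, recording_id=None):
    """Hypothetical helper: return (method, url) for a delete or recover call."""
    url = f"{BASE_URL}/videosdk/sessions/{encode_id(session_id)}/recordings"
    if recording_id is not None:
        # Narrow the call from the whole session to one recording file.
        url += "/" + encode_id(recording_id)

    if action == "delete":
        return "DELETE", url
    if action == "recover":
        return "PUT", url + "/status"
    raise ValueError(f"unsupported action: {action}")


method, url = recording_call("recover", "abc==", recording_id="rec1")
print(method, url)
# PUT https://api.zoom.us/v2/videosdk/sessions/abc%3D%3D/recordings/rec1/status
```

Omitting `recording_id` widens a delete to all of the session's recordings, so callers may want to guard that case explicitly.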

### Sessions

| Method | Endpoint | Summary | Operation ID |
|--------|----------|---------|-------------|
| GET | `/videosdk/sessions` | List sessions | `sessions` |
| POST | `/videosdk/sessions` | Create a session | `Createasession` |
| DELETE | `/videosdk/sessions/{sessionId}` | Delete a session | `sessionDelete` |
| GET | `/videosdk/sessions/{sessionId}` | Get session details | `sessionDetail` |
| PATCH | `/videosdk/sessions/{sessionId}/events` | Use in-session events controls | `inSessionEventsControl` |
| GET | `/videosdk/sessions/{sessionId}/livestream` | Get session live stream details | `getLiveStreamDetails` |
| PATCH | `/videosdk/sessions/{sessionId}/livestream` | Update a session live stream | `sessionLiveStreamUpdate` |
| PATCH | `/videosdk/sessions/{sessionId}/livestream/status` | Update session livestream status | `sessionLiveStreamStatusUpdate` |
| PATCH | `/videosdk/sessions/{sessionId}/rtms_app/status` | Update Realtime Media Streams (RTMS) app status | `updateSessionRtmsAppStatus` |
| POST | `/videosdk/sessions/{sessionId}/sip_dialing` | Get a session SIP URI with passcode | `GetASessionSIPURIWithPasscode` |
| PUT | `/videosdk/sessions/{sessionId}/status` | Update session status | `sessionStatus` |
| GET | `/videosdk/sessions/{sessionId}/stream_ingestions` | List session streaming ingestions | `Listsessionstreamingingestions` |
| GET | `/videosdk/sessions/{sessionId}/users` | List session users | `sessionUsers` |
| GET | `/videosdk/sessions/{sessionId}/users/qos` | List session users QoS | `sessionUsersQOS` |
| GET | `/videosdk/sessions/{sessionId}/users/sharing` | Get sharing/recording details | `sessionParticipantShare` |
| GET | `/videosdk/sessions/{sessionId}/users/{userId}/qos` | Get session user QoS | `sessionUserQOS` |
| GET | `/videosdk/stream_ingestions` | List stream ingestions | `Liststreamingestions` |
| POST | `/videosdk/stream_ingestions` | Create a stream ingestion | `Createastreamingestion` |
| DELETE | `/videosdk/stream_ingestions/{streamId}` | Delete a stream ingestion | `Deleteastreamingestion` |
| GET | `/videosdk/stream_ingestions/{streamId}` | Get a stream ingestion | `Getastreamingestion` |
| PATCH | `/videosdk/stream_ingestions/{streamId}` | Update a stream ingestion | `Updateastreamingestion` |
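
List operations such as `sessionUsers` may return results across several pages. This is a minimal sketch of token-based pagination, assuming the `page_size` and `next_page_token` parameters and a `users` response key, none of which this inventory specifies. The `iter_items` helper is hypothetical, and the HTTP call is injected as `fetch_json` so the example runs offline against made-up pages.

```python
from urllib.parse import urlencode

BASE_URL = "https://api.zoom.us/v2"


def iter_items(fetch_json, path, items_key, page_size=30):
    """Hypothetical helper: yield items from every page of a list endpoint."""
    # Assumption: pagination uses page_size and next_page_token.
    params = {"page_size": page_size}
    while True:
        page = fetch_json(f"{BASE_URL}{path}?{urlencode(params)}")
        yield from page.get(items_key, [])
        token = page.get("next_page_token")
        if not token:
            # A missing or empty token is treated as the last page.
            return
        params["next_page_token"] = token


# Made-up responses standing in for real API pages.
fake_pages = iter([
    {"users": [{"id": "u1"}, {"id": "u2"}], "next_page_token": "t2"},
    {"users": [{"id": "u3"}], "next_page_token": ""},
])
users = list(
    iter_items(lambda url: next(fake_pages), "/videosdk/sessions/s1/users", "users")
)
print([user["id"] for user in users])  # ['u1', 'u2', 'u3']
```

In real use, `fetch_json` would send an authenticated GET request and decode the JSON response.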

### Video SDK Reports

| Method | Endpoint | Summary | Operation ID |
|--------|----------|---------|-------------|
| GET | `/videosdk/report/cloud_recording` | Get cloud recording usage report | `vsdkReportCloudRecording` |
| GET | `/videosdk/report/daily` | Get daily usage report | `vsdkReportDaily` |
| GET | `/videosdk/report/operationlogs` | Get operation logs report | `vsdkReportOperationLogs` |
| GET | `/videosdk/report/telephone` | Get telephone report | `vsdkReportTelephone` |
| GET | `/videosdk/report/webhook_logs` | Get webhook logs | `getWebhookLogs` |
