# Zoom Virtual Agent API

Authoritative endpoint inventory for Zoom Virtual Agent (ZVA). This file mirrors the official Zoom API Hub OpenAPI document for this product area.

## Canonical Source

- OpenAPI JSON: https://developers.zoom.us/api-hub/virtual-agent/methods/endpoints.json
- Base URL: `https://api.zoom.us/v2`
- Authentication details: [authentication.md](authentication.md)

## Notes

- Endpoint methods and paths below are generated from the official Zoom API Hub `paths` object.
- Scopes are defined per operation and often use granular scope names. Check the operation's API Hub page for the exact scopes before implementing a call.
- Use this file for endpoint discovery and inventory. Use `../examples/` for orchestration patterns, not as the canonical source of path names.

## Coverage

| Metric | Value |
|--------|-------|
| Endpoint operations | 12 |
| Path templates | 9 |
| Tags | 2 |

## Tag Index

| Tag | Operations |
|-----|------------|
| Knowledge Management | 7 |
| Report | 5 |
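
The coverage and tag counts can be recomputed from the OpenAPI `paths` object to check this file for drift. Below is a minimal sketch, assuming the document follows the standard OpenAPI layout (path, then lowercase HTTP method, then an operation object with a `tags` array). The `summarize` helper is hypothetical, and `sample_spec` is a hand-written subset of the tables in this file, not the real `endpoints.json`.

```python
from collections import Counter

# Path items can also hold non-operation keys such as "parameters".
HTTP_METHODS = {"get", "put", "post", "delete", "options", "head", "patch", "trace"}


def summarize(spec):
    """Hypothetical helper: count operations, path templates, and tags."""
    per_tag = Counter()
    operations = 0
    for path_item in spec["paths"].values():
        for key, operation in path_item.items():
            if key not in HTTP_METHODS:
                continue  # skip keys that are not operations
            operations += 1
            # Assumption: each operation lists its tags in a "tags" array.
            per_tag.update(operation.get("tags", []))
    return {
        "operations": operations,
        "path_templates": len(spec["paths"]),
        "tags": len(per_tag),
        "per_tag": dict(per_tag),
    }


# Illustrative subset only, not the real endpoints.json content.
sample_spec = {
    "paths": {
        "/km/kbs/{kbId}/articles": {
            "parameters": [],
            "get": {"operationId": "GetArticles", "tags": ["Knowledge Management"]},
            "post": {"operationId": "CreateArticle", "tags": ["Knowledge Management"]},
        },
        "/virtual_agent/report/surveys": {
            "get": {"operationId": "GetZVASurveys", "tags": ["Report"]},
        },
    }
}

summary = summarize(sample_spec)
print(summary["operations"], summary["path_templates"], summary["tags"])  # 3 2 2
```

Operations outnumber path templates because one path can expose several methods: `/km/kbs/{kbId}/articles/{articleId}` alone accounts for three.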

## Endpoints by Tag

### Knowledge Management

| Method | Endpoint | Summary | Operation ID |
|--------|----------|---------|-------------|
| GET | `/km/kbs/{kbId}/articles` | Get articles | `GetArticles` |
| POST | `/km/kbs/{kbId}/articles` | Create article | `CreateArticle` |
| DELETE | `/km/kbs/{kbId}/articles/{articleId}` | Delete article | `DeleteArticle` |
| GET | `/km/kbs/{kbId}/articles/{articleId}` | Get article | `GetArticle` |
| PUT | `/km/kbs/{kbId}/articles/{articleId}` | Update article | `UpdateArticle` |
| POST | `/km/kbs/{kbId}/sync` | Create sync request | `CreateSyncRequest` |
| GET | `/km/kbs/{kbId}/sync/{syncId}` | Get sync | `GetSync` |
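
A minimal sketch of turning an operation ID from this table into a request against the base URL. It assumes OAuth bearer-token authentication and JSON request bodies; see [authentication.md](authentication.md) for token details and the API Hub page for each body schema. The `build_request` helper, the token, and the IDs are hypothetical, and the request is built but not sent.

```python
import json
from urllib.parse import quote
from urllib.request import Request

BASE_URL = "https://api.zoom.us/v2"

# Operation ID -> (HTTP method, path template), copied from the table.
KM_OPERATIONS = {
    "GetArticles": ("GET", "/km/kbs/{kbId}/articles"),
    "CreateArticle": ("POST", "/km/kbs/{kbId}/articles"),
    "DeleteArticle": ("DELETE", "/km/kbs/{kbId}/articles/{articleId}"),
    "GetArticle": ("GET", "/km/kbs/{kbId}/articles/{articleId}"),
    "UpdateArticle": ("PUT", "/km/kbs/{kbId}/articles/{articleId}"),
    "CreateSyncRequest": ("POST", "/km/kbs/{kbId}/sync"),
    "GetSync": ("GET", "/km/kbs/{kbId}/sync/{syncId}"),
}


def build_request(operation_id, token, body=None, **path_params):
    """Hypothetical helper: build (but do not send) a request for an operation."""
    method, template = KM_OPERATIONS[operation_id]
    # Percent-encode each ID so characters like "/" stay inside one path segment.
    encoded = {name: quote(str(value), safe="") for name, value in path_params.items()}
    url = BASE_URL + template.format(**encoded)  # KeyError if a parameter is missing

    # Assumption: bearer-token auth and JSON request bodies.
    headers = {"Authorization": f"Bearer {token}"}
    data = None
    if body is not None:
        data = json.dumps(body).encode("utf-8")
        headers["Content-Type"] = "application/json"
    return Request(url, data=data, headers=headers, method=method)


# Placeholder token and IDs for illustration only.
req = build_request("GetSync", "ACCESS_TOKEN", kbId="kb-123", syncId="sync/1")
print(req.get_method(), req.full_url)
# GET https://api.zoom.us/v2/km/kbs/kb-123/sync/sync%2F1
```

Keying on operation ID keeps each method paired with its path, which matters because several operations share a path template. Pass the result to `urllib.request.urlopen` to send it.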

### Report

| Method | Endpoint | Summary | Operation ID |
|--------|----------|---------|-------------|
| GET | `/virtual_agent/report/engagements` | Get ZVA engagements | `GetZVAEngagements` |
| GET | `/virtual_agent/report/engagements/query_details` | Get ZVA query details | `GetZVAQueryDetails` |
| GET | `/virtual_agent/report/engagements/variables` | Get ZVA variable details | `GetZVAengagementvariabledetails` |
| GET | `/virtual_agent/report/surveys` | Get ZVA Surveys | `GetZVASurveys` |
| GET | `/virtual_agent/report/transcripts` | Get ZVA transcripts | `GetZVATranscripts` |
