# REST API - Webinars

Webinar management endpoints.

## Overview

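Use these endpoints to create, retrieve, update, and delete Zoom webinars, and to list or add their registrants. Paths are relative to the API base URL, `https://api.zoom.us/v2`.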

## Endpoints

### Create Webinar

```http
POST /users/{userId}/webinars
```

Example request body (`start_time` is in UTC, `duration` is in minutes):

```json
{
  "topic": "My Webinar",
  "type": 5,
  "start_time": "2024-01-15T10:00:00Z",
  "duration": 60,
  "settings": {
    "host_video": true,
    "panelists_video": true,
    "registration_type": 1
  }
}
```
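
A minimal sketch of this call with `curl`. The `create_webinar` helper and the `ZOOM_API_BASE` and `ZOOM_ACCESS_TOKEN` variables are hypothetical names, and bearer-token auth is assumed.

```bash
# Assumption: base URL, overridable through a hypothetical variable.
ZOOM_API_BASE="${ZOOM_API_BASE:-https://api.zoom.us/v2}"

# Hypothetical helper. Usage: create_webinar <userId>
# Expects an OAuth access token in ZOOM_ACCESS_TOKEN (assumed name).
create_webinar() {
  curl --silent --show-error --fail \
    --request POST "${ZOOM_API_BASE}/users/$1/webinars" \
    --header "Authorization: Bearer ${ZOOM_ACCESS_TOKEN}" \
    --header "Content-Type: application/json" \
    --data '{
      "topic": "My Webinar",
      "type": 5,
      "start_time": "2024-01-15T10:00:00Z",
      "duration": 60,
      "settings": {
        "host_video": true,
        "panelists_video": true,
        "registration_type": 1
      }
    }'
}
```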

### Get Webinar

```http
GET /webinars/{webinarId}
```
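
One way to fetch a webinar by ID, assuming bearer-token auth. `get_webinar`, `ZOOM_API_BASE`, and `ZOOM_ACCESS_TOKEN` are hypothetical names.

```bash
# Assumption: base URL, overridable through a hypothetical variable.
ZOOM_API_BASE="${ZOOM_API_BASE:-https://api.zoom.us/v2}"

# Hypothetical helper. Usage: get_webinar <webinarId>
# Writes the response body to stdout; the token variable name is assumed.
get_webinar() {
  curl --silent --show-error --fail \
    --header "Authorization: Bearer ${ZOOM_ACCESS_TOKEN}" \
    "${ZOOM_API_BASE}/webinars/$1"
}
```

With `--fail`, `curl` exits non-zero on HTTP 400 and above, so a script can branch on a failed lookup with `if get_webinar "$id"; then`.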

### Update Webinar

```http
PATCH /webinars/{webinarId}
```
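
A sketch of a partial update that sends only the field being changed. It assumes the endpoint accepts the same field names as the create body; `set_webinar_duration`, `ZOOM_API_BASE`, and `ZOOM_ACCESS_TOKEN` are hypothetical names.

```bash
# Assumption: base URL, overridable through a hypothetical variable.
ZOOM_API_BASE="${ZOOM_API_BASE:-https://api.zoom.us/v2}"

# Hypothetical helper. Usage: set_webinar_duration <webinarId> <minutes>
# Discards the response body and prints only the HTTP status code.
# Assumption: "duration" is accepted here as it is on create.
set_webinar_duration() {
  curl --silent --show-error \
    --output /dev/null --write-out '%{http_code}' \
    --request PATCH "${ZOOM_API_BASE}/webinars/$1" \
    --header "Authorization: Bearer ${ZOOM_ACCESS_TOKEN}" \
    --header "Content-Type: application/json" \
    --data "{\"duration\": $2}"
}
```

The helper reports the status code on the assumption that a successful update returns `204 No Content`, which leaves no body to inspect.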

### Delete Webinar

```http
DELETE /webinars/{webinarId}
```
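
A minimal delete sketch. The optional `occurrence_id` query parameter, meant to target a single occurrence of a recurring webinar, is an assumption, and `delete_webinar`, `ZOOM_API_BASE`, and `ZOOM_ACCESS_TOKEN` are hypothetical names.

```bash
# Assumption: base URL, overridable through a hypothetical variable.
ZOOM_API_BASE="${ZOOM_API_BASE:-https://api.zoom.us/v2}"

# Hypothetical helper. Usage: delete_webinar <webinarId> [occurrenceId]
delete_webinar() {
  local url="${ZOOM_API_BASE}/webinars/$1"

  # Assumption: occurrence_id limits the delete to one occurrence.
  if [ -n "${2:-}" ]; then
    url="${url}?occurrence_id=$2"
  fi

  curl --silent --show-error --fail \
    --request DELETE "$url" \
    --header "Authorization: Bearer ${ZOOM_ACCESS_TOKEN}"
}
```

Called with only a webinar ID, the helper sends no query string and targets the webinar as a whole.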

### List Webinar Registrants

```http
GET /webinars/{webinarId}/registrants
```
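
A sketch that fetches one page of registrants, assuming the list is paginated with `page_size` and `next_page_token` query parameters. `list_registrants`, `ZOOM_API_BASE`, and `ZOOM_ACCESS_TOKEN` are hypothetical names.

```bash
# Assumption: base URL, overridable through a hypothetical variable.
ZOOM_API_BASE="${ZOOM_API_BASE:-https://api.zoom.us/v2}"

# Hypothetical helper. Usage: list_registrants <webinarId> [nextPageToken]
# --get moves the --data-urlencode pairs into the query string.
# The ${2:+...} expansion adds the token only when one was passed.
# Assumption: page_size and next_page_token are the pagination parameters.
list_registrants() {
  curl --silent --show-error --fail --get \
    --header "Authorization: Bearer ${ZOOM_ACCESS_TOKEN}" \
    --data-urlencode "page_size=100" \
    ${2:+--data-urlencode "next_page_token=$2"} \
    "${ZOOM_API_BASE}/webinars/$1/registrants"
}
```

Under that assumption, pass the `next_page_token` from each response into the next call and stop once it comes back empty.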

### Add Registrant

```http
POST /webinars/{webinarId}/registrants
```
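
A minimal sketch of adding a registrant to a webinar that has registration enabled. The body fields `email`, `first_name`, and `last_name` are assumptions, and `add_registrant`, `ZOOM_API_BASE`, and `ZOOM_ACCESS_TOKEN` are hypothetical names.

```bash
# Assumption: base URL, overridable through a hypothetical variable.
ZOOM_API_BASE="${ZOOM_API_BASE:-https://api.zoom.us/v2}"

# Hypothetical helper.
# Usage: add_registrant <webinarId> <email> <firstName> <lastName>
add_registrant() {
  local body
  # Assumed field names. Values are inserted as-is, without JSON escaping.
  body="$(printf '{"email": "%s", "first_name": "%s", "last_name": "%s"}' "$2" "$3" "$4")"

  curl --silent --show-error --fail \
    --request POST "${ZOOM_API_BASE}/webinars/$1/registrants" \
    --header "Authorization: Bearer ${ZOOM_ACCESS_TOKEN}" \
    --header "Content-Type: application/json" \
    --data "$body"
}
```

Because `printf` does not escape quotes or backslashes, build the body with a JSON-aware tool when the values come from user input.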

## Webinar Types

| Type | `type` value | Description |
|------|--------------|-------------|
| Webinar | 5 | One-time webinar |
| Recurring (no fixed time) | 6 | Recurring webinar with no set schedule |
| Recurring (fixed time) | 9 | Recurring webinar that follows a set schedule |
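
A sketch of how the create body might differ by type. `webinar_payload` is a hypothetical helper, and the `recurrence` object with its fields (`type`, `repeat_interval`, `weekly_days`, `end_times`) and their encodings is an assumption to confirm against the API reference.

```bash
# Hypothetical helper. Usage: webinar_payload <5|6|9>
# Prints a create-webinar JSON body for the given type value.
webinar_payload() {
  case "$1" in
    5) # One-time webinar: a single start time.
      printf '%s\n' '{"topic": "My Webinar", "type": 5, "start_time": "2024-01-15T10:00:00Z", "duration": 60}'
      ;;
    6) # No fixed time: no start time is sent.
      printf '%s\n' '{"topic": "My Webinar", "type": 6}'
      ;;
    9) # Assumed encoding: recurrence type 2 = weekly, weekly_days "2" = Monday, 8 occurrences.
      printf '%s\n' '{"topic": "My Webinar", "type": 9, "start_time": "2024-01-15T10:00:00Z", "duration": 60, "recurrence": {"type": 2, "repeat_interval": 1, "weekly_days": "2", "end_times": 8}}'
      ;;
    *)
      echo "unknown webinar type: $1" >&2
      return 1
      ;;
  esac
}
```

The output can be passed to the create endpoint with `--data "$(webinar_payload 9)"`.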

## Required Scopes

- `webinar:read` - View webinars
- `webinar:write` - Create/update/delete webinars
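
A small sketch for checking a scope before making a call, assuming the granted scopes are available as a space-delimited string, the usual OAuth 2.0 format. `has_scope` and the sample `granted` value are hypothetical.

```bash
# Hypothetical helper. Usage: has_scope "<granted scopes>" <required scope>
# Padding both sides with spaces forces a whole-scope match.
has_scope() {
  case " $1 " in
    *" $2 "*) return 0 ;;
    *) return 1 ;;
  esac
}

# Hypothetical value: a token that was granted read access only.
granted="webinar:read"

if has_scope "$granted" "webinar:write"; then
  echo "token can modify webinars"
else
  echo "missing scope: webinar:write"
fi
```

The match is exact, so a scope that merely starts with the required name does not count as granted.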

## Resources

- **API Reference**: https://developers.zoom.us/docs/api/rest/reference/zoom-api/methods/#tag/Webinars
