# Zoom Whiteboard API

Authoritative endpoint inventory for Whiteboard. This file mirrors the official Zoom API Hub OpenAPI document for this product area.

## Canonical Source

- OpenAPI JSON: https://developers.zoom.us/api-hub/whiteboard/methods/endpoints.json
- Base URL: `https://api.zoom.us/v2`
- Authentication details: [authentication.md](authentication.md)
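
A minimal sketch of how the base URL and an access token combine into a request. It assumes the token is sent as an OAuth `Bearer` header and that bodies are JSON; confirm both in [authentication.md](authentication.md). The `build_request` helper is hypothetical, not part of any Zoom SDK.

```python
import json
import urllib.request

BASE_URL = "https://api.zoom.us/v2"


def build_request(method, path, token, body=None):
    """Hypothetical helper: build (but do not send) an API request."""
    # Assumption: the access token is passed as a Bearer credential.
    headers = {"Authorization": f"Bearer {token}"}
    data = None
    if body is not None:
        # Assumption: operations that take a body accept JSON.
        data = json.dumps(body).encode("utf-8")
        headers["Content-Type"] = "application/json"
    return urllib.request.Request(
        BASE_URL + path, data=data, headers=headers, method=method
    )
```

Pass the result to `urllib.request.urlopen` to send it.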

## Notes

- Endpoint methods and paths below are generated from the official Zoom API Hub `paths` object.
- Scopes are defined per operation and are often granular. Check the API Hub operation page for the exact scopes before implementing a call.
- Use this file for endpoint discovery and inventory. Use `../examples/` for orchestration patterns, not as the canonical source of path names.

## Coverage

| Metric | Value |
|--------|-------|
| Endpoint operations | 32 |
| Path templates | 21 |
| Tags | 8 |

## Tag Index

| Tag | Operations |
|-----|------------|
| Archiving | 3 |
| Collaborator | 4 |
| Document | 5 |
| Export | 3 |
| File | 2 |
| Import | 2 |
| Project | 12 |
| Settings | 1 |
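
The Coverage and Tag Index counts can be rechecked against the OpenAPI JSON. This sketch assumes the document uses the standard OpenAPI layout (`paths`, then lowercase HTTP methods, then `tags`) and counts each operation under its first tag. The `summarize` helper is hypothetical.

```python
from collections import Counter

# Path items may also hold non-operation keys such as "parameters".
HTTP_METHODS = {"get", "put", "post", "delete", "options", "head", "patch", "trace"}


def summarize(spec):
    """Hypothetical helper: count operations, path templates, and tags."""
    paths = spec["paths"]
    per_tag = Counter()
    for path_item in paths.values():
        for key, operation in path_item.items():
            if key in HTTP_METHODS:
                # Assumption: the first tag is the one used for grouping.
                tags = operation.get("tags") or ["(untagged)"]
                per_tag[tags[0]] += 1
    return {
        "operations": sum(per_tag.values()),
        "path_templates": len(paths),
        "tags": dict(per_tag),
    }
```

Counts that differ from 32 operations, 21 path templates, and 8 tags suggest the upstream document has changed since this inventory was generated.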

## Endpoints by Tag

### Archiving

| Method | Endpoint | Summary | Operation ID |
|--------|----------|---------|-------------|
| GET | `/whiteboards/sessions` | List whiteboards sessions | `Createwhiteboardsarchivefiles` |
| GET | `/whiteboards/sessions/activity/download/{path}` | Download Whiteboards activity file | `Downloadwhiteboardsactivityfile` |
| GET | `/whiteboards/sessions/{seesionId}` | List whiteboard sessions activities | `Listwhiteboardsessionsarchivedfiles` |
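
Placeholders in these templates have to be filled and percent-encoded before a request is sent. The sketch below uses `{seesionId}` exactly as it is spelled in the table; the placeholder name never reaches the final URL. Whether slashes inside `{path}` should be encoded is not stated here, so the hypothetical `expand_path` helper leaves that choice to the caller.

```python
import re
from urllib.parse import quote


def expand_path(template, params, keep_slashes=()):
    """Hypothetical helper: replace {name} placeholders with encoded values."""

    def substitute(match):
        name = match.group(1)
        # Assumption: "/" is encoded unless the caller opts out for this name.
        safe = "/" if name in keep_slashes else ""
        # A missing parameter raises KeyError instead of producing a bad URL.
        return quote(str(params[name]), safe=safe)

    return re.sub(r"\{(\w+)\}", substitute, template)
```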

### Collaborator

| Method | Endpoint | Summary | Operation ID |
|--------|----------|---------|-------------|
| GET | `/whiteboards/{whiteboardId}/collaborator` | Get collaborators of a whiteboard | `GetAWhiteboardCollaborator` |
| PATCH | `/whiteboards/{whiteboardId}/collaborator` | Update whiteboard collaborators | `UpdateAWhiteboardCollaborator` |
| POST | `/whiteboards/{whiteboardId}/collaborator` | Share a whiteboard to new users or team chat channels. | `AddAWhiteboardCollaborator` |
| DELETE | `/whiteboards/{whiteboardId}/collaborator/{collaboratorId}` | Remove the collaborator from a whiteboard | `DeleteAWhiteboardCollaborator` |
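
One way these operations fit together is a sync: read the current collaborators with GET, then add, update, or remove to reach a desired set. This sketch only plans the calls. The `plan_collaborator_sync` helper, the email keys, and the role values are assumptions, and the planned changes still need mapping to the request schema on each operation page.

```python
from urllib.parse import quote


def plan_collaborator_sync(whiteboard_id, current, desired):
    """Hypothetical helper: return (method, path, changes) tuples.

    current: {email: (collaborator_id, role)}, derived from the GET response
    desired: {email: role}
    """
    base = f"/whiteboards/{quote(whiteboard_id, safe='')}/collaborator"
    added = {e: r for e, r in desired.items() if e not in current}
    changed = {
        e: r for e, r in desired.items() if e in current and current[e][1] != r
    }
    plan = []
    # Assumption: POST and PATCH each accept several collaborators per call.
    if added:
        plan.append(("POST", base, added))
    if changed:
        plan.append(("PATCH", base, changed))
    # DELETE targets one collaborator ID per call, as its path template shows.
    for email, (collaborator_id, _role) in current.items():
        if email not in desired:
            path = f"{base}/{quote(collaborator_id, safe='')}"
            plan.append(("DELETE", path, None))
    return plan
```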

### Document

| Method | Endpoint | Summary | Operation ID |
|--------|----------|---------|-------------|
| GET | `/whiteboards` | List all whiteboards | `ListWhiteboards` |
| POST | `/whiteboards` | Create a new whiteboard | `newWhiteboardCreate` |
| DELETE | `/whiteboards/{whiteboardId}` | Delete a whiteboard | `DeleteAWhiteboard` |
| GET | `/whiteboards/{whiteboardId}` | Get a whiteboard | `GetAWhiteboard` |
| PUT | `/whiteboards/{whiteboardId}` | Update whiteboard basic information | `UpdateAWhiteboardMetadata` |

### Export

| Method | Endpoint | Summary | Operation ID |
|--------|----------|---------|-------------|
| POST | `/whiteboards/export` | Create whiteboard export | `Createwhiteboardsexport` |
| GET | `/whiteboards/export/task/{taskId}` | Download whiteboard export | `Downloadwhiteboardexport` |
| GET | `/whiteboards/export/task/{taskId}/status` | Get whiteboard export generation status | `Getwhiteboardexportdatagenerationstatus` |

### File

| Method | Endpoint | Summary | Operation ID |
|--------|----------|---------|-------------|
| POST | `/whiteboards/files` | Upload file for whiteboard import | `Uploadfileforwhiteboardimport` |
| GET | `/whiteboards/{whiteboardId}/files/{fileId}` | Download imported whiteboard file | `Downloadembeddedwhiteboardfile` |

### Import

| Method | Endpoint | Summary | Operation ID |
|--------|----------|---------|-------------|
| POST | `/whiteboards/import` | Create a new whiteboard by import | `CreateWhiteboardImport` |
| GET | `/whiteboards/import/{taskId}/status` | Get whiteboard import status | `GetWhiteboardimportstatus` |

### Project

| Method | Endpoint | Summary | Operation ID |
|--------|----------|---------|-------------|
| GET | `/whiteboards/projects` | List all projects | `Listallprojects` |
| POST | `/whiteboards/projects` | Create a new project | `Createproject` |
| DELETE | `/whiteboards/projects/{projectId}` | Delete a project | `Deleteproject` |
| GET | `/whiteboards/projects/{projectId}` | Get a project | `Getaproject` |
| PATCH | `/whiteboards/projects/{projectId}` | Update project basic information | `Updateproject` |
| GET | `/whiteboards/projects/{projectId}/collaborators` | Get collaborators of a project | `Getcollaboratorsofaproject` |
| PATCH | `/whiteboards/projects/{projectId}/collaborators` | Update project collaborators | `Updateprojectcollaborators` |
| POST | `/whiteboards/projects/{projectId}/collaborators` | Share a project to new users | `Shareaprojecttonewusers` |
| DELETE | `/whiteboards/projects/{projectId}/collaborators/{collaboratorId}` | Remove the collaborator from a project | `Removethecollaboratorfromaproject` |
| GET | `/whiteboards/projects/{projectId}/subprojects` | List subprojects | `listSubProjects` |
| DELETE | `/whiteboards/projects/{projectId}/whiteboards` | Remove whiteboards from a project | `Removewhiteboardsfromaproject` |
| POST | `/whiteboards/projects/{projectId}/whiteboards` | Move whiteboards to a project | `Movewhiteboardstoproject` |
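
Project routes use the plural `collaborators`, while whiteboard routes use the singular `collaborator`. A small sketch that keeps the difference in one place; the paths come from the Collaborator and Project tables, and the `collaborator_path` helper and its `kind` labels are hypothetical.

```python
from urllib.parse import quote

# Hypothetical labels mapped to the path templates in this inventory.
TEMPLATES = {
    "whiteboard": "/whiteboards/{}/collaborator",
    "project": "/whiteboards/projects/{}/collaborators",
}


def collaborator_path(kind, resource_id, collaborator_id=None):
    """Return the collection path, or the single-collaborator path for DELETE."""
    path = TEMPLATES[kind].format(quote(resource_id, safe=""))
    if collaborator_id is not None:
        path += "/" + quote(collaborator_id, safe="")
    return path
```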

### Settings

| Method | Endpoint | Summary | Operation ID |
|--------|----------|---------|-------------|
| PATCH | `/whiteboards/{whiteboardId}/share_setting` | Update whiteboard share setting | `UpdateAWhiteboardShareSetting` |
