# Zoom Workforce Management API

Authoritative endpoint inventory for Workforce Management. This file mirrors the official Zoom API Hub OpenAPI document for this product area.

## Canonical Source

- OpenAPI JSON: https://developers.zoom.us/api-hub/workforce-management/methods/endpoints.json
- Base URL: `https://api.zoom.us/v2`
- Authentication details: [authentication.md](authentication.md)

## Notes

- Endpoint methods and paths below are generated from the `paths` object of the official Zoom API Hub OpenAPI document.
- Scopes are defined per operation and often use granular scope names. Check the API Hub operation page for the exact scopes before you implement a call.
- Use this file for endpoint discovery and inventory. Use `../examples/` for orchestration patterns, not as the canonical source of path names.

## Coverage

| Metric | Value |
|--------|-------|
| Endpoint operations | 12 |
| Path templates | 9 |
| Tags | 5 |

## Tag Index

| Tag | Operations |
|-----|------------|
| Forecasts | 2 |
| Imports | 2 |
| Organizational Groups | 5 |
| Reports | 2 |
| Schedules | 1 |
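
The coverage and tag counts can be recomputed from the OpenAPI JSON to check whether this inventory has drifted. This is a minimal sketch, assuming the document follows the standard OpenAPI layout (`paths`, then HTTP method, then an operation with a `tags` list) and can be fetched without authentication. The helpers `summarize` and `load_spec` are hypothetical names.

```python
import json
from collections import Counter
from urllib.request import urlopen

SPEC_URL = "https://developers.zoom.us/api-hub/workforce-management/methods/endpoints.json"

# A path item can also hold non-operation keys such as "parameters".
HTTP_METHODS = {"get", "put", "post", "delete", "options", "head", "patch", "trace"}


def summarize(spec):
    """Hypothetical helper: count operations, path templates, and tags."""
    paths = spec.get("paths", {})
    operations = 0
    per_tag = Counter()
    for path_item in paths.values():
        for method, operation in path_item.items():
            if method not in HTTP_METHODS:
                continue
            operations += 1
            # Assumption: each operation lists its tags under "tags".
            per_tag.update(operation.get("tags", []))
    return {
        "operations": operations,
        "path_templates": len(paths),
        "tags": len(per_tag),
        "per_tag": dict(per_tag),
    }


def load_spec(url=SPEC_URL):
    """Hypothetical helper: download and parse the OpenAPI JSON."""
    # Assumption: the URL is publicly readable.
    with urlopen(url, timeout=30) as response:
        return json.load(response)
```

Call `summarize(load_spec())` and compare the result with the tables. Operations outnumber path templates because one path can expose several methods.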

## Endpoints by Tag

### Forecasts

| Method | Endpoint | Summary | Operation ID |
|--------|----------|---------|-------------|
| GET | `/workforce-management/forecasts` | List forecasts | `Listforecasts` |
| GET | `/workforce-management/forecasts/{forecastId}/scheduling-groups/{schedulingGroupId}` | Get a forecast for a scheduling group | `Getforecastofschedulinggroup` |
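
The second forecast path takes two path parameters. A minimal sketch of filling them in, assuming an OAuth access token sent as a `Bearer` header (see [authentication.md](authentication.md)); `forecast_request` and the sample IDs and token are hypothetical.

```python
from urllib.parse import quote
from urllib.request import Request

BASE_URL = "https://api.zoom.us/v2"


def forecast_request(token, forecast_id, scheduling_group_id):
    """Hypothetical helper: build (but do not send) the GET request."""
    # Percent-encode each ID so reserved characters cannot alter the path.
    path = (
        f"/workforce-management/forecasts/{quote(forecast_id, safe='')}"
        f"/scheduling-groups/{quote(scheduling_group_id, safe='')}"
    )
    # Assumption: Bearer token authentication.
    headers = {"Authorization": f"Bearer {token}"}
    return Request(BASE_URL + path, headers=headers, method="GET")


# Placeholder values for illustration only.
request = forecast_request("ACCESS_TOKEN", "forecast-1", "group-1")
print(request.get_method(), request.full_url)
```

Pass the request to `urllib.request.urlopen` to send it.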

### Imports

| Method | Endpoint | Summary | Operation ID |
|--------|----------|---------|-------------|
| POST | `/workforce-management/imports/historical-queue-metrics` | Upload historical queue metrics | `Uploadhistoricalqueuemetrics` |
| GET | `/workforce-management/imports/{importId}/historical-queue-metrics` | Get historical queue metrics import metadata | `Viewhistoricalqueuemetricimoprtmeta` |
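
The two import operations appear to form a pair: upload the metrics, then look up the import's metadata by `importId`. This sketch only builds the two requests. It uses `Bearer` token authentication. The payload format is not listed in this inventory, so the caller supplies the body and content type. Both function names are hypothetical.

```python
from urllib.parse import quote
from urllib.request import Request

BASE_URL = "https://api.zoom.us/v2"
IMPORTS = "/workforce-management/imports"


def upload_request(token, body, content_type):
    """Hypothetical helper: POST the historical queue metrics payload."""
    # The body format must come from the API Hub operation page.
    headers = {
        "Authorization": f"Bearer {token}",
        "Content-Type": content_type,
    }
    url = f"{BASE_URL}{IMPORTS}/historical-queue-metrics"
    return Request(url, data=body, headers=headers, method="POST")


def import_metadata_request(token, import_id):
    """Hypothetical helper: GET metadata for an earlier upload."""
    url = f"{BASE_URL}{IMPORTS}/{quote(import_id, safe='')}/historical-queue-metrics"
    headers = {"Authorization": f"Bearer {token}"}
    return Request(url, headers=headers, method="GET")
```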

### Organizational Groups

| Method | Endpoint | Summary | Operation ID |
|--------|----------|---------|-------------|
| GET | `/workforce-management/organizational-groups` | Get multiple organizational groups | `getMultipleOrganizationalGroups` |
| POST | `/workforce-management/organizational-groups` | Create an organizational group | `createOrganizationalGroup` |
| DELETE | `/workforce-management/organizational-groups/{organizationalGroupId}` | Delete organizational group | `deleteOrganizationalGroup` |
| GET | `/workforce-management/organizational-groups/{organizationalGroupId}` | Get a single organizational group | `getOrganizationalGroup` |
| PATCH | `/workforce-management/organizational-groups/{organizationalGroupId}` | Update an organizational group | `updateOrganizationalGroup` |
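
These five operations share two path templates, so one option is to key requests by operation ID. A minimal sketch, assuming `Bearer` token authentication and JSON request bodies; `build_request` and the sample ID are hypothetical, so check the request schema on the API Hub operation page.

```python
import json
from urllib.parse import quote
from urllib.request import Request

BASE_URL = "https://api.zoom.us/v2"
COLLECTION = "/workforce-management/organizational-groups"
ITEM = COLLECTION + "/{organizationalGroupId}"

# Operation ID -> (HTTP method, path template), taken from the table.
OPERATIONS = {
    "getMultipleOrganizationalGroups": ("GET", COLLECTION),
    "createOrganizationalGroup": ("POST", COLLECTION),
    "deleteOrganizationalGroup": ("DELETE", ITEM),
    "getOrganizationalGroup": ("GET", ITEM),
    "updateOrganizationalGroup": ("PATCH", ITEM),
}


def build_request(operation_id, token, body=None, **path_params):
    """Hypothetical helper: build (but do not send) a request."""
    method, template = OPERATIONS[operation_id]
    encoded = {key: quote(value, safe="") for key, value in path_params.items()}
    # str.format raises KeyError when a required path parameter is missing.
    url = BASE_URL + template.format(**encoded)
    headers = {"Authorization": f"Bearer {token}"}  # assumption: Bearer auth
    data = None
    if body is not None:
        # Assumption: create and update accept JSON bodies.
        data = json.dumps(body).encode("utf-8")
        headers["Content-Type"] = "application/json"
    return Request(url, data=data, headers=headers, method=method)


# "group-1" is a placeholder ID.
request = build_request(
    "getOrganizationalGroup",
    "ACCESS_TOKEN",
    organizationalGroupId="group-1",
)
print(request.get_method(), request.full_url)
```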

### Reports

| Method | Endpoint | Summary | Operation ID |
|--------|----------|---------|-------------|
| GET | `/workforce-management/reports/adherence/agents` | List agents' adherence data | `listAdherenceAgents` |
| GET | `/workforce-management/reports/schedules/agents` | List all schedule agents | `listScheduleAgents` |
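
Report results may span several pages. The sketch below iterates over them with the Zoom REST `next_page_token` parameter and response field, and uses `Bearer` token authentication. Response fields do not appear in this inventory, so look up the key that holds the rows on the API Hub operation page and pass it as `items_key`. The helper names are hypothetical.

```python
import json
from urllib.parse import urlencode
from urllib.request import Request, urlopen

BASE_URL = "https://api.zoom.us/v2"
ADHERENCE_PATH = "/workforce-management/reports/adherence/agents"


def http_get_json(url, token):
    """Hypothetical helper: send a GET request and parse the JSON response."""
    # Bearer token authentication.
    request = Request(url, headers={"Authorization": f"Bearer {token}"})
    with urlopen(request, timeout=30) as response:
        return json.load(response)


def iter_report(path, token, items_key, params=None, fetch=http_get_json):
    """Hypothetical helper: yield rows from every page of a report."""
    query = dict(params or {})
    while True:
        url = BASE_URL + path
        if query:
            url += "?" + urlencode(query)
        page = fetch(url, token)
        # items_key names the response key that holds the rows.
        yield from page.get(items_key, [])
        # An empty or missing token marks the last page.
        next_token = page.get("next_page_token")
        if not next_token:
            return
        query["next_page_token"] = next_token
```

For example, `list(iter_report(ADHERENCE_PATH, token, items_key))` collects all rows. The `fetch` argument lets you substitute a stub in tests.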

### Schedules

| Method | Endpoint | Summary | Operation ID |
|--------|----------|---------|-------------|
| GET | `/workforce-management/schedules/agents` | List all schedule agents | `listSchedules` |
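
`listSchedules` shares its summary with `listScheduleAgents` under Reports but uses a different path, so identify it by path or operation ID. A minimal sketch of calling it and surfacing the error body on failure, assuming `Bearer` token authentication and a JSON response; `list_schedules` is a hypothetical name, and any query parameters must come from the API Hub operation page.

```python
import json
from urllib.error import HTTPError
from urllib.parse import urlencode
from urllib.request import Request, urlopen

URL = "https://api.zoom.us/v2/workforce-management/schedules/agents"


def list_schedules(token, params=None, opener=urlopen):
    """Hypothetical helper: call listSchedules and return the parsed body."""
    url = URL + ("?" + urlencode(params) if params else "")
    # Assumption: Bearer token authentication.
    request = Request(url, headers={"Authorization": f"Bearer {token}"})
    try:
        with opener(request, timeout=30) as response:
            return json.load(response)  # assumption: JSON response
    except HTTPError as err:
        # Include the response body in the message to help diagnose the failure.
        detail = err.read().decode("utf-8", errors="replace")
        raise RuntimeError(f"listSchedules failed with HTTP {err.code}: {detail}") from err
```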
