# Zoom Docs API

Authoritative endpoint inventory for Zoom Docs. This file mirrors the official Zoom API Hub OpenAPI document for this product area.

## Canonical Source

- OpenAPI JSON: https://developers.zoom.us/api-hub/zoom-docs/methods/endpoints.json
- Base URL: `https://api.zoom.us/v2`
- Authentication details: [authentication.md](authentication.md)
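
A minimal sketch of how the base URL combines with a path template from this file. It assumes an OAuth access token sent as a `Bearer` header and JSON request bodies; confirm both in [authentication.md](authentication.md). The helper `build_request`, the token, and the file ID are hypothetical.

```python
import json
import urllib.parse
import urllib.request

BASE_URL = "https://api.zoom.us/v2"


def build_request(method, template, token, body=None, **params):
    """Hypothetical helper: expand a path template into an unsent request."""
    # Percent-encode each ID so it stays inside a single path segment.
    quoted = {k: urllib.parse.quote(str(v), safe="") for k, v in params.items()}
    url = BASE_URL + template.format(**quoted)

    # Assumption: bearer-token authentication.
    headers = {"Authorization": f"Bearer {token}"}
    data = None
    if body is not None:
        # Assumption: the operation accepts a JSON body.
        data = json.dumps(body).encode("utf-8")
        headers["Content-Type"] = "application/json"
    return urllib.request.Request(url, data=data, headers=headers, method=method)


# Placeholder token and file ID; nothing is sent over the network here.
request = build_request("GET", "/docs/files/{fileId}", "ACCESS_TOKEN", fileId="abc123")
print(request.get_method(), request.full_url)
# GET https://api.zoom.us/v2/docs/files/abc123
```

Pass the result to `urllib.request.urlopen` to send it.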

## Notes

- Endpoint methods and paths below are generated from the official Zoom API Hub `paths` object.
- Scopes are defined per operation and are frequently granular. Check the operation's API Hub page for the exact scopes before implementing a call.
- Use this file for endpoint discovery and inventory. Use `../examples/` for orchestration patterns, not as the canonical source of path names.

## Coverage

| Metric | Value |
|--------|-------|
| Endpoint operations | 16 |
| Path templates | 11 |
| Tags | 6 |

## Tag Index

| Tag | Operations |
|-----|------------|
| Collaborator | 4 |
| Export | 2 |
| File Management | 5 |
| File Uploads | 1 |
| General Access | 2 |
| Import | 2 |
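
The coverage metrics and tag counts can be recomputed from the OpenAPI `paths` object to check whether this inventory has drifted. This is a minimal sketch, assuming the JSON follows the standard OpenAPI layout with `tags` on each operation. The `coverage` helper is hypothetical, and `sample` is a hand-written fragment, not the real document.

```python
from collections import Counter

# Path item keys that denote operations; others (e.g. "parameters") are skipped.
HTTP_METHODS = {"get", "put", "post", "delete", "options", "head", "patch", "trace"}


def coverage(spec):
    """Hypothetical helper: return (operations, path templates, count per tag)."""
    paths = spec["paths"]
    operations = 0
    tags = Counter()
    for item in paths.values():
        for key, operation in item.items():
            if key in HTTP_METHODS:
                operations += 1
                # Assumption: each operation lists its tags under "tags".
                tags.update(operation.get("tags", []))
    return operations, len(paths), dict(tags)


# Illustrative fragment containing only the two Export operations.
sample = {
    "paths": {
        "/docs/exports": {"post": {"tags": ["Export"]}},
        "/docs/exports/{exportId}/status": {"get": {"tags": ["Export"]}},
    }
}
print(coverage(sample))
# (2, 2, {'Export': 2})
```

Run against the full OpenAPI JSON, the result should match the tables above (16 operations, 11 path templates, 6 tags) unless the API has changed.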

## Endpoints by Tag

### Collaborator

| Method | Endpoint | Summary | Operation ID |
|--------|----------|---------|-------------|
| GET | `/docs/files/{fileId}/collaborators` | List collaborators of a file | `ListCollaborators` |
| POST | `/docs/files/{fileId}/collaborators` | Add collaborators for a file | `AddCollaborators` |
| DELETE | `/docs/files/{fileId}/collaborators/{collaboratorId}` | Remove a collaborator from a file | `RemoveACollaborator` |
| PATCH | `/docs/files/{fileId}/collaborators/{collaboratorId}` | Modify a collaborator’s role on a file | `ModifyCollaboratorRole` |
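
The four operations share two path templates: the collection for list and add, and the item for remove and modify. A minimal sketch of that mapping follows. The `Collaborators` class and the injected `call(method, path, body)` function are hypothetical, and request bodies are left to the caller because their schemas are not listed here.

```python
from urllib.parse import quote


class Collaborators:
    """Hypothetical wrapper around the Collaborator operations of one file."""

    def __init__(self, call, file_id):
        # Assumption: call(method, path, body) sends an authenticated request.
        self._call = call
        self._collection = f"/docs/files/{quote(file_id, safe='')}/collaborators"

    def _item(self, collaborator_id):
        return f"{self._collection}/{quote(collaborator_id, safe='')}"

    def list(self):  # ListCollaborators
        return self._call("GET", self._collection, None)

    def add(self, body):  # AddCollaborators
        return self._call("POST", self._collection, body)

    def remove(self, collaborator_id):  # RemoveACollaborator
        return self._call("DELETE", self._item(collaborator_id), None)

    def modify_role(self, collaborator_id, body):  # ModifyCollaboratorRole
        return self._call("PATCH", self._item(collaborator_id), body)
```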

### Export

| Method | Endpoint | Summary | Operation ID |
|--------|----------|---------|-------------|
| POST | `/docs/exports` | Create a file export | `Createafileexport` |
| GET | `/docs/exports/{exportId}/status` | Get file export status | `Getfileexportstatus` |

### File Management

| Method | Endpoint | Summary | Operation ID |
|--------|----------|---------|-------------|
| POST | `/docs/files` | Create a new file | `CreateDoc` |
| DELETE | `/docs/files/{fileId}` | Delete a file | `DeleteFile` |
| GET | `/docs/files/{fileId}` | Get metadata of a file | `QueryFileMetadata` |
| PATCH | `/docs/files/{fileId}` | Modify metadata of a file | `ModifyMetadata` |
| GET | `/docs/files/{fileId}/children` | List all children of a file | `ListAllChildren` |

### File Uploads

| Method | Endpoint | Summary | Operation ID |
|--------|----------|---------|-------------|
| POST | `/docs/file_uploads` | Create file upload for docs import or attachments | `Uploadfilefordocsimportorattachments` |

### General Access

| Method | Endpoint | Summary | Operation ID |
|--------|----------|---------|-------------|
| GET | `/docs/files/{fileId}/general_access_setting` | Get the general access setting of a file | `GetFileGeneralAccess` |
| PATCH | `/docs/files/{fileId}/general_access_setting` | Modify the general access setting of a file | `ModifyFileGeneralAccess` |

### Import

| Method | Endpoint | Summary | Operation ID |
|--------|----------|---------|-------------|
| POST | `/docs/imports` | Create a new file by import | `Createanewfilebyimport` |
| GET | `/docs/imports/{importId}/status` | Get file import status | `Getdocsfileimportstatus` |
