# Common Errors - HTTP Status Codes and Zoom Error Codes

Reference for the HTTP status codes and common Zoom error codes returned by the Zoom REST API, with causes and solutions.

## HTTP Status Codes

### 2XX - Success

| Status | Description | Action |
|--------|-------------|--------|
| `200 OK` | Request succeeded | Parse response body |
| `201 Created` | Resource created | Check `Location` header for new resource URL |
| `204 No Content` | Request succeeded, no body | Do not parse a body; common for update (`PATCH`) and `DELETE` operations |

### 4XX - Client Errors

| Status | Description | Common Causes | Solution |
|--------|-------------|---------------|----------|
| `400 Bad Request` | Invalid request | Missing required fields, invalid JSON, validation errors | Check request body format and required fields |
| `401 Unauthorized` | Authentication failed | Invalid/expired token, missing `Authorization` header | Refresh access token, check token format |
| `403 Forbidden` | Permission denied | Missing scopes, user lacks permission, shared access not granted | Add required scopes, check user role |
| `404 Not Found` | Resource doesn't exist | Invalid userId/meetingId, wrong `me` keyword usage | Verify resource ID, check `me` keyword rules |
| `409 Conflict` | Resource conflict | Email already exists, duplicate operation | Use unique identifiers |
| `429 Too Many Requests` | Rate limit exceeded | Too many requests per second/day | Implement exponential backoff, throttle requests |

### 5XX - Server Errors

| Status | Description | Action |
|--------|-------------|--------|
| `500 Internal Server Error` | Zoom server error | Retry with exponential backoff |
| `502 Bad Gateway` | Gateway error | Retry after delay |
| `503 Service Unavailable` | Zoom service down | Check [status.zoom.us](https://status.zoom.us), retry later |
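
The status tables above can be sketched as a small dispatcher that picks a next step before the body is inspected. The function name `nextAction` and the returned labels are hypothetical, chosen only for illustration.

```javascript
// Hypothetical helper: map an HTTP status to a coarse next step.
// The labels are illustrative and are not part of the Zoom API.
function nextAction(status) {
  if (status === 204) return 'done'; // Success with no body to parse
  if (status >= 200 && status < 300) return 'parse-body';
  if (status === 401) return 'refresh-token';
  if (status === 429 || status >= 500) return 'retry-with-backoff';
  if (status >= 400) return 'fix-request'; // 400, 403, 404, 409: resending unchanged will not help
  return 'unexpected';
}

console.log(nextAction(204)); // done
console.log(nextAction(503)); // retry-with-backoff
```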

## Zoom Error Codes

When an API call fails, Zoom returns a JSON body with a Zoom-specific `code` (separate from the HTTP status) and a `message`:

```json
{
  "code": 300,
  "message": "Request Body should be a valid JSON object."
}
```

### Common Zoom Error Codes

| Code | HTTP | Message | Cause | Solution |
|------|------|---------|-------|----------|
| `300` | 400 | Invalid request | Bad JSON, validation error | Check request body structure |
| `124` | 400 | Invalid parameter | Wrong parameter type/value | Validate parameters against API docs |
| `200` | 401 | Invalid credentials | Incorrect OAuth token | Refresh access token |
| `201` | 401 | Access token expired | Token expired | Request new token |
| `1001` | 404 | User does not exist | Invalid userId or wrong `me` usage | Check userId, review `me` keyword rules |
| `300` | 404 | Meeting not found | Invalid meetingId | Verify meeting exists |
| `3000` | 404 | Cannot access webinar info | Webinar doesn't exist or no access | Check webinarId and scopes |
| `200` | 429 | Rate limit exceeded | Too many requests | Implement rate limiting |
| `4700` | 401 | Invalid access token | Token missing scopes | Add required scopes in app config |
| `3001` | 403 | Not allowed to access | Missing permission | Upgrade user role or add scope |
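
Codes `200` and `300` each appear under two HTTP statuses in this table, so the code alone does not identify the problem. A minimal sketch of a lookup keyed on both values, assuming the pairings listed above hold for your endpoint (`SOLUTIONS` and `lookupSolution` are hypothetical names):

```javascript
// Hypothetical lookup table keyed by "status:code".
// Assumption: the status/code pairings match the table above.
const SOLUTIONS = new Map([
  ['400:300', 'Check request body structure'],
  ['404:300', 'Verify meeting exists'],
  ['401:200', 'Refresh access token'],
  ['429:200', 'Implement rate limiting']
]);

function lookupSolution(status, code) {
  // Fall back to the message text for any pairing not listed
  return SOLUTIONS.get(`${status}:${code}`) ?? 'Read the message field for details';
}

console.log(lookupSolution(400, 300)); // Check request body structure
console.log(lookupSolution(404, 300)); // Verify meeting exists
```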

## Detailed Error Scenarios

### 401 Unauthorized

#### Scenario 1: Token Expired

```json
{
  "code": 201,
  "message": "Access token is expired."
}
```

**Solution:**
```javascript
async function apiCallWithRetry(url, options) {
  try {
    const response = await fetch(url, options);
    
    if (response.status === 401) {
      const error = await response.json();
      
      if (error.code === 201) {
        // Token expired - refresh and retry
        const newToken = await refreshAccessToken();
        options.headers['Authorization'] = `Bearer ${newToken}`;
        return await fetch(url, options);
      }
    }
    
    return response;
  } catch (error) {
    console.error('API call failed:', error);
    throw error;
  }
}
```

#### Scenario 2: Missing/Invalid Token

```json
{
  "code": 200,
  "message": "Invalid credentials."
}
```

**Solution:**
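- Check that the `Authorization` header is present: `Authorization: Bearer ACCESS_TOKEN`
- Verify you are sending the OAuth access token (a JWT-formatted string), not the refresh token or client secret
- Ensure the token was issued for the account you are calling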
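
The first two checks can run locally before a request is sent. A minimal sketch, assuming the token has the usual three-segment JWT shape (`buildAuthHeaders` is a hypothetical helper):

```javascript
// Hypothetical helper: fail fast on a missing or malformed token.
function buildAuthHeaders(accessToken) {
  const token = (accessToken ?? '').trim();
  if (!token) throw new Error('Access token is missing');

  // Assumption: three base64url segments separated by dots (header.payload.signature)
  if (!/^[\w-]+\.[\w-]+\.[\w-]+$/.test(token)) {
    throw new Error('Access token is not JWT-shaped');
  }

  return { 'Authorization': `Bearer ${token}` };
}

console.log(buildAuthHeaders('aaa.bbb.ccc').Authorization); // Bearer aaa.bbb.ccc
```

This checks the shape only. It cannot tell whether the token is still valid or which account it belongs to.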

#### Scenario 3: Missing Scopes

```json
{
  "code": 4700,
  "message": "Invalid access token, does not contain scopes."
}
```

**Solution:**
1. Go to your app on Zoom Marketplace
2. Add required scopes (e.g., `meeting:write:admin`)
3. Request new access token with updated scopes
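
After step 3, you can confirm the new token carries the scopes you added. A minimal sketch, assuming the token response includes a space-delimited `scope` string as in standard OAuth 2.0 (`missingScopes` and the sample values are hypothetical):

```javascript
// Hypothetical helper: list required scopes the token was not granted.
// Assumption: tokenResponse.scope is a space-delimited string.
function missingScopes(tokenResponse, required) {
  const granted = new Set((tokenResponse.scope ?? '').split(' ').filter(Boolean));
  return required.filter(scope => !granted.has(scope));
}

const tokenResponse = { scope: 'meeting:write' }; // Sample value
console.log(missingScopes(tokenResponse, ['meeting:write:admin']).join(', ')); // meeting:write:admin
```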

### 403 Forbidden

#### Scenario 1: Missing Permission

```json
{
  "code": 3001,
  "message": "This user is not allowed to access this resource."
}
```

**Solution:**
- Verify user has appropriate role (Admin, Owner)
- Check if endpoint requires admin-level scopes
- Use account-level scope (e.g., `meeting:write:admin` instead of `meeting:write`)

#### Scenario 2: Shared Access Permissions

```json
{
  "code": 3001,
  "message": "Authenticated user has not permitted access to the targeted resource."
}
```

**Cause:** The user hasn't granted shared access permissions to your app.

**Solution:** Direct the user to [Allowing Apps Access to Shared Access Permissions](https://support.zoom.us/hc/en-us/articles/4413265586189).
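
Both 403 scenarios above carry the same `code`, so only the `message` separates them. One possible way to tell them apart, assuming the message wording matches the samples above (`diagnoseForbidden` and its labels are hypothetical):

```javascript
// Hypothetical helper: distinguish the two 403 scenarios by message text.
// Assumption: the wording matches the sample responses and may change over time.
function diagnoseForbidden(error) {
  const message = (error.message ?? '').toLowerCase();
  return message.includes('has not permitted access')
    ? 'shared-access'  // Ask the user to allow shared access permissions
    : 'role-or-scope'; // Check the user's role and admin-level scopes
}

console.log(diagnoseForbidden({
  code: 3001,
  message: 'Authenticated user has not permitted access to the targeted resource.'
})); // shared-access
```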

### 404 Not Found

#### Scenario 1: User Not Found (Wrong `me` Usage)

```json
{
  "code": 1001,
  "message": "User does not exist: user@example.com"
}
```

**Cause:** Passing a user ID or email address as `userId` from a User OAuth app, which must use `me` instead.

**Solution:**
```javascript
// WRONG (User OAuth app)
fetch('https://api.zoom.us/v2/users/user@example.com', {
  headers: { 'Authorization': `Bearer ${userToken}` }
});

// CORRECT (User OAuth app)
fetch('https://api.zoom.us/v2/users/me', {
  headers: { 'Authorization': `Bearer ${userToken}` }
});
```
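
If one codebase serves both user-level and account-level apps, the choice can live in a single helper. A minimal sketch, assuming account-level tokens address users by ID or email (`userUrl` and the `'user-oauth'` label are hypothetical):

```javascript
// Hypothetical helper: pick the user path segment for the app type.
function userUrl(appType, userId) {
  // User OAuth apps use `me`; other app types are assumed to pass an ID or email
  const segment = appType === 'user-oauth' ? 'me' : encodeURIComponent(userId);
  return `https://api.zoom.us/v2/users/${segment}`;
}

console.log(userUrl('user-oauth', 'user@example.com')); // https://api.zoom.us/v2/users/me
console.log(userUrl('account', 'user@example.com'));    // https://api.zoom.us/v2/users/user%40example.com
```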

#### Scenario 2: Meeting/Resource Not Found

```json
{
  "code": 300,
  "message": "Meeting not found."
}
```

**Causes:**
- Meeting deleted
- Meeting expired (30 days after last use)
- Invalid meetingId
- Wrong UUID encoding

**Solution for UUID:**
```javascript
// UUID starts with / or contains // → double-encode
const uuid = '/xyzAbC123==';
const encoded = encodeURIComponent(encodeURIComponent(uuid));
fetch(`https://api.zoom.us/v2/meetings/${encoded}`, { headers });
```
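
When UUIDs arrive at runtime, the rule has to be applied conditionally. A minimal sketch, assuming all other UUIDs need only a single round of URL encoding (`encodeMeetingUuid` is a hypothetical helper):

```javascript
// Hypothetical helper: double-encode only when the UUID starts with / or contains //.
function encodeMeetingUuid(uuid) {
  const once = encodeURIComponent(uuid);
  const needsDouble = uuid.startsWith('/') || uuid.includes('//');
  // Assumption: single encoding is sufficient for every other UUID
  return needsDouble ? encodeURIComponent(once) : once;
}

console.log(encodeMeetingUuid('/xyzAbC123==')); // %252FxyzAbC123%253D%253D
console.log(encodeMeetingUuid('xyzAbC123=='));  // xyzAbC123%3D%3D
```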

### 429 Too Many Requests

```json
{
  "code": 200,
  "message": "You have reached the maximum per-second rate limit for this API."
}
```

**Solution:** Honor the `Retry-After` header when present, and fall back to exponential backoff otherwise:

```javascript
async function apiCallWithBackoff(url, options, maxRetries = 3) {
  for (let attempt = 1; attempt <= maxRetries; attempt++) {
    const response = await fetch(url, options);

    if (response.status === 429) {
      const retryAfter = response.headers.get('Retry-After') || Math.pow(2, attempt);
      console.log(`Rate limited. Retrying after ${retryAfter}s`);
      await sleep(retryAfter * 1000);
      continue;
    }

    return response;
  }

  throw new Error('Max retries exceeded');
}

function sleep(ms) {
  return new Promise(resolve => setTimeout(resolve, ms));
}
```

**Check rate limit headers:**
```javascript
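// `response` is the object returned by fetch(); absent headers read as null
function logRateLimit(response) {
  const remaining = response.headers.get('X-RateLimit-Remaining');
  const type = response.headers.get('X-RateLimit-Type');
  console.log(`Rate limit remaining: ${remaining} (${type})`);
}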
```
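
The remaining count can also drive proactive throttling, slowing down before a 429 occurs. A minimal sketch; `throttleDelayMs`, the threshold of 5, and the 1000 ms pause are assumptions to tune for your workload:

```javascript
// Hypothetical helper: how long to pause before the next request.
// Assumption: threshold and pauseMs are arbitrary starting values.
function throttleDelayMs(headers, threshold = 5, pauseMs = 1000) {
  const raw = headers.get('X-RateLimit-Remaining');
  if (raw == null) return 0; // Header absent: nothing to act on
  return Number(raw) <= threshold ? pauseMs : 0;
}
```

Call it as `await sleep(throttleDelayMs(response.headers))` between requests. A short pause only helps with per-second limits, not a daily limit.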

## Validation Error Responses

### Field Validation Errors

```json
{
  "code": 300,
  "message": "Validation Failed.",
  "errors": [
    {
      "field": "start_time",
      "message": "Invalid field."
    },
    {
      "field": "type",
      "message": "Invalid field."
    }
  ]
}
```

**Solution:**
- Check each field's format in API documentation
- Verify required fields are present
- Ensure data types match (number vs string)

### Common Field Errors

| Field | Error | Cause | Fix |
|-------|-------|-------|-----|
| `start_time` | Invalid field | Wrong format | Use `yyyy-MM-ddTHH:mm:ssZ` |
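| `type` | Invalid field | Invalid meeting type | Use `1` (instant), `2` (scheduled), `3` (recurring, no fixed time), or `8` (recurring, fixed time) |
| `email` | Invalid field | Invalid email format | Send a full address such as `user@example.com` |
| `duration` | Invalid field | Duration too long | Shorten the duration (in minutes); the maximum varies by plan |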
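
Some of these errors can be caught before the request is sent. A minimal sketch using the formats in the table above; `formatStartTime` and `findInvalidFields` are hypothetical helpers, and the plan-specific duration limit is not checked:

```javascript
// Hypothetical helper: format a Date as yyyy-MM-ddTHH:mm:ssZ (UTC, no milliseconds).
function formatStartTime(date) {
  return date.toISOString().replace(/\.\d{3}Z$/, 'Z');
}

// Hypothetical helper: return the names of fields that look invalid.
// Fields that are not present are skipped.
function findInvalidFields(meeting) {
  const checks = {
    start_time: v => /^\d{4}-\d{2}-\d{2}T\d{2}:\d{2}:\d{2}Z$/.test(v),
    type: v => [1, 2, 3, 8].includes(v), // Must be a number, not a string
    duration: v => Number.isInteger(v) && v > 0 // Assumption: positive whole number
  };
  return Object.keys(checks).filter(f => f in meeting && !checks[f](meeting[f]));
}

const startTime = formatStartTime(new Date(Date.UTC(2025, 0, 15, 10, 0, 0)));
console.log(startTime); // 2025-01-15T10:00:00Z
console.log(findInvalidFields({ start_time: startTime, type: '2' }).join(', ')); // type
```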

## Error Response Structure

### Standard Error

```json
{
  "code": 300,
  "message": "Descriptive error message"
}
```

### Validation Error

```json
{
  "code": 300,
  "message": "Validation Failed.",
  "errors": [
    {
      "field": "field_name",
      "message": "Error description"
    }
  ]
}
```
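
The two structures differ only in the optional `errors` array, so they can be folded into one shape for callers. A minimal sketch; `normalizeError` and its `fieldErrors` property are hypothetical names, and it assumes at most one entry per field:

```javascript
// Hypothetical helper: merge standard and validation errors into one shape.
function normalizeError(status, body) {
  const errors = Array.isArray(body.errors) ? body.errors : [];
  return {
    status,
    code: body.code,
    message: body.message,
    // Assumption: one entry per field; a repeated field keeps its last message
    fieldErrors: Object.fromEntries(errors.map(e => [e.field, e.message]))
  };
}

const normalized = normalizeError(400, {
  code: 300,
  message: 'Validation Failed.',
  errors: [{ field: 'start_time', message: 'Invalid field.' }]
});
console.log(normalized.fieldErrors.start_time); // Invalid field.
```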

## Error Handling Best Practices

### 1. Parse Error Response

```javascript
async function handleApiResponse(response) {
  if (!response.ok) {
    const error = await response.json();
    
    console.error(`API Error ${response.status}:`, error);
    
    // Check for validation errors
    if (error.errors && Array.isArray(error.errors)) {
      error.errors.forEach(err => {
        console.error(`- Field "${err.field}": ${err.message}`);
      });
    }
    
    throw new Error(`${error.code}: ${error.message}`);
  }
  
  return await response.json();
}
```

### 2. Retry with Exponential Backoff

```javascript
async function retryWithBackoff(fn, maxRetries = 3, baseDelay = 1000) {
  for (let attempt = 1; attempt <= maxRetries; attempt++) {
    try {
      return await fn();
    } catch (error) {
      const isRetryable = error.status >= 500 || error.status === 429;
      
      if (!isRetryable || attempt === maxRetries) {
        throw error;
      }
      
      const delay = baseDelay * Math.pow(2, attempt - 1);
      const jitter = Math.random() * 1000;  // Add randomness
      
      console.log(`Retry attempt ${attempt} after ${delay + jitter}ms`);
      await sleep(delay + jitter);
    }
  }
}
```

### 3. Log Errors with Context

```javascript
function logApiError(error, context) {
  const logEntry = {
    timestamp: new Date().toISOString(),
    status: error.status,
    code: error.code,
    message: error.message,
    context: {
      endpoint: context.endpoint,
      method: context.method,
      userId: context.userId
    }
  };
  
  console.error('API Error:', JSON.stringify(logEntry, null, 2));
  
  // Send to monitoring service
  // monitoring.track(logEntry);
}
```

### 4. User-Friendly Error Messages

```javascript
function getUserFriendlyError(error) {
  const errorMap = {
    1001: 'User not found. Please check the email address.',
    300: 'Invalid request. Please check your input.',
    201: 'Your session has expired. Please sign in again.',
    4700: 'Permission denied. Please contact your administrator.',
    200: 'Too many requests. Please try again in a few moments.'
  };
  
  return errorMap[error.code] || 'An unexpected error occurred. Please try again.';
}
```

## Troubleshooting Checklist

### Quick Diagnostic Steps

1. **Check HTTP status code** - Indicates error category (auth, validation, server)
2. **Read error message** - Provides specific details
3. **Check Zoom error code** - Maps to specific issue
4. **Verify authentication** - Token valid, scopes present
5. **Check rate limits** - Monitor `X-RateLimit-Remaining` header
6. **Test with Postman** - Isolate code vs API issue
7. **Check Zoom Status** - Visit [status.zoom.us](https://status.zoom.us)

### Common Fixes

| Symptom | Check | Fix |
|---------|-------|-----|
| 401 Unauthorized | Token expiry | Refresh access token |
| 404 User not found | `me` keyword usage | Use `me` for User OAuth |
| 404 Meeting not found | UUID encoding | Double-encode UUIDs that start with `/` or contain `//` |
| 403 Forbidden | Scopes | Add required scopes in app config |
| 429 Rate limit | Request rate | Implement throttling |
| 400 Validation error | Request body | Check field formats in docs |

## Related Documentation

- **[API Architecture](../concepts/api-architecture.md)** - `me` keyword, UUID encoding, time formats
- **[Rate Limiting Strategy](../concepts/rate-limiting-strategy.md)** - Handle 429 errors
- **[Authentication Flows](../concepts/authentication-flows.md)** - Token refresh patterns
- **[Common Issues](common-issues.md)** - Practical troubleshooting

## Resources

- [Error Codes Documentation](https://developers.zoom.us/docs/api/errors/)
- [Zoom Status Page](https://status.zoom.us/)
- [Developer Forum](https://devforum.zoom.us/)
