# Common Issues (REST API)

This guide complements `common-errors.md`, which covers HTTP status codes and Zoom error codes.

## Pagination

- Some endpoints use `next_page_token`.
- Others use `page_number` + `page_size`.
- For large accounts, never assume one response holds the full result set: keep requesting pages until none remain.
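
Both pagination styles can be sketched as small generators. This is a minimal sketch, not an official client: `fetch_page` is a hypothetical callable that performs one authenticated GET and returns the decoded JSON. The `items_key` argument, the `page_count` field, and "an empty token means the last page" are assumptions to check against the endpoint you call.

```python
from typing import Any, Callable, Iterator

# Hypothetical transport: takes query params, returns one decoded JSON page.
FetchPage = Callable[[dict[str, Any]], dict[str, Any]]


def paginate_by_token(fetch_page: FetchPage, items_key: str, page_size: int = 100) -> Iterator[Any]:
    """Yield items from an endpoint that uses next_page_token."""
    params: dict[str, Any] = {"page_size": page_size}
    while True:
        page = fetch_page(dict(params))
        # Tolerate a missing or null item list instead of crashing.
        yield from page.get(items_key) or []
        token = page.get("next_page_token")
        # Assumption: a missing or empty token marks the last page.
        if not token:
            return
        params["next_page_token"] = token


def paginate_by_number(fetch_page: FetchPage, items_key: str, page_size: int = 100) -> Iterator[Any]:
    """Yield items from an endpoint that uses page_number + page_size."""
    page_number = 1
    while True:
        page = fetch_page({"page_number": page_number, "page_size": page_size})
        items = page.get(items_key) or []
        yield from items
        # Assumption: the response may report page_count; otherwise stop on an empty page.
        page_count = page.get("page_count")
        if not items or (page_count is not None and page_number >= page_count):
            return
        page_number += 1
```

Neither loop treats a page shorter than `page_size` as the end of the data, so a partial page does not silently truncate the results.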

## Token Expiry / Scopes

- `Access token is expired`: refresh the token (User OAuth) or request a new one (S2S).
- `does not contain scopes`: add the missing scopes to the app in Marketplace, then have users re-authorize (User OAuth).
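
The two errors need different handling: an expired token can be replaced and the call retried, while a missing scope needs an app configuration change. One way to sketch that split follows. `ApiError`, `MissingScopeError`, `call`, and `get_token` are hypothetical names, and matching on message text is an assumption made for brevity (the codes in `common-errors.md` may be a sturdier signal).

```python
from typing import Callable, TypeVar

T = TypeVar("T")


class ApiError(Exception):
    """Hypothetical error carrying the API response's message text."""


class MissingScopeError(Exception):
    """Hypothetical error for a scope problem that a retry will not fix."""


def call_with_token_retry(call: Callable[[str], T], get_token: Callable[[bool], str]) -> T:
    """Run call(token), replacing the token and retrying once if it has expired.

    get_token(force_new) is hypothetical: False may return a cached token, True
    refreshes it (User OAuth) or requests a new one (S2S).
    """
    try:
        return call(get_token(False))
    except ApiError as err:
        # Assumption: these substrings appear in the error message.
        message = str(err)
        if "does not contain scopes" in message:
            raise MissingScopeError(message) from err
        if "Access token is expired" not in message:
            raise
    # Reached only when the first attempt failed with an expired token.
    return call(get_token(True))
```

Retrying only once keeps a persistent credential problem from turning into an endless token loop.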

## Webhooks

- Webhook delivery is at-least-once, so the same event can arrive more than once: design idempotent handlers.
- Verify the signature on every request and respond to the `endpoint.url_validation` event.
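
A framework-agnostic sketch of signature checking, URL validation, and deduplication could look like this. It uses the `x-zm-request-timestamp` and `x-zm-signature` headers, the `v0` HMAC-SHA256 message format, and the `plainToken`/`encryptedToken` fields. `handle_webhook`, `process`, `seen`, and `event_key` are hypothetical, and `event_key` is your own function that returns a deduplication key for an event.

```python
import hashlib
import hmac
import json
from typing import Any, Callable


def hmac_hex(secret: str, message: bytes) -> str:
    """Return the hex HMAC-SHA256 digest of message."""
    return hmac.new(secret.encode(), message, hashlib.sha256).hexdigest()


def handle_webhook(
    secret: str,
    headers: dict[str, str],
    raw_body: bytes,
    seen: set[str],
    event_key: Callable[[dict[str, Any]], str],
    process: Callable[[dict[str, Any]], None],
) -> tuple[int, dict[str, str]]:
    """Hypothetical handler returning (HTTP status, JSON response body)."""
    # Expects lowercase header names; the signed message is "v0:{timestamp}:{body}".
    timestamp = headers.get("x-zm-request-timestamp", "")
    expected = "v0=" + hmac_hex(secret, b"v0:" + timestamp.encode() + b":" + raw_body)
    received = headers.get("x-zm-signature", "")
    # Constant-time comparison avoids leaking the signature through timing.
    if not hmac.compare_digest(expected.encode(), received.encode()):
        return 401, {}

    event = json.loads(raw_body)
    if event.get("event") == "endpoint.url_validation":
        # Echo plainToken along with its HMAC as encryptedToken.
        plain = event["payload"]["plainToken"]
        return 200, {"plainToken": plain, "encryptedToken": hmac_hex(secret, plain.encode())}

    # event_key must return the same key each time the same event is delivered.
    key = event_key(event)
    if key not in seen:
        process(event)
        # Record the key only after success, so a failed event can be reprocessed.
        seen.add(key)
    return 200, {}
```

The signature is computed over the raw bytes because re-serializing parsed JSON can change them. The in-memory `seen` set is only for illustration: a real deployment would need a shared, durable store.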

## See Also

- `common-errors.md`
- `token-scope-playbook.md`

