---
title: "Forum-Derived Top Questions (REST API)"
---

# Forum-Derived Top Questions (REST API)

This is a checklist of the most common forum questions for **Zoom REST API** integrations.

## Fast Routing Questions (Ask First)

- App type: **Server-to-Server OAuth** vs **User OAuth (authorization_code / PKCE)**
- Target endpoints: meetings, webinars, recordings, users, reports, team chat
- Acting as: account-level automation vs per-user actions
- Exact error: HTTP status + Zoom error `code` + `message`
- Scopes: which scopes are on the token, and whether they match what the endpoint requires
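
The error and scope questions can be collected in one step. This is a minimal sketch, assuming the error body is JSON with `code` and `message`, the token's scopes arrive as a space-separated string, and any one of the endpoint's listed scopes is sufficient. `summarize_error` is a hypothetical helper, and the sample body and scope names are illustrative only.

```python
import json


def summarize_error(http_status, body, token_scopes, accepted_scopes):
    """Hypothetical helper: gather the triage facts for a failed API call."""
    try:
        payload = json.loads(body)
    except ValueError:
        payload = {}  # body was not JSON (e.g. an HTML error page)
    if not isinstance(payload, dict):
        payload = {}

    granted = set(token_scopes.split())  # assumption: space-separated scopes
    return {
        "http_status": http_status,
        "code": payload.get("code"),
        "message": payload.get("message", body),
        "granted_scopes": sorted(granted),
        # Assumption: any one accepted scope is enough for the endpoint.
        "scope_match": bool(granted & set(accepted_scopes)),
    }


# Illustrative values, not a captured Zoom response.
summary = summarize_error(
    401,
    '{"code": 124, "message": "Invalid access token."}',
    token_scopes="meeting:read user:read",
    accepted_scopes=["recording:read"],
)
print(summary)
```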

## “Invalid access token” / “does not contain scopes”

Common causes to cover:
- wrong OAuth app type for the use case
- token from the wrong account/app
- scopes not granted or not activated
- using `me` incorrectly (User OAuth vs S2S OAuth rules)
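
One way to avoid the `me` mix-up is to choose the user segment from the app type. This sketch assumes `me` resolves to the authorizing user under User OAuth, and that S2S OAuth calls should name the target user explicitly; check the rule for the endpoint you call. The base URL and `/users/{userId}/meetings` path are examples, and `user_meetings_url` and the `app_type` labels are hypothetical.

```python
from urllib.parse import quote

API_BASE = "https://api.zoom.us/v2"  # assumed base URL


def user_meetings_url(app_type, user_id=None):
    """Hypothetical helper: build a per-user URL for the given app type."""
    if app_type == "user_oauth":
        user = "me"  # assumption: the user who authorized the app
    elif app_type == "s2s_oauth":
        if not user_id:
            raise ValueError("S2S OAuth: pass a user ID or email explicitly")
        user = user_id
    else:
        raise ValueError(f"unknown app type: {app_type}")
    # Percent-encode the segment, leaving "@" readable for email addresses.
    return f"{API_BASE}/users/{quote(user, safe='@')}/meetings"


print(user_meetings_url("user_oauth"))
print(user_meetings_url("s2s_oauth", "host@example.com"))
```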

## Server-to-Server OAuth Migration

Common asks:
- “How do I switch from JWT app type to S2S OAuth?”
- “What is `grant_type=account_credentials` and `account_id`?”

Answer pattern:
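- explain that the Marketplace JWT app type is deprecated for the REST API
- show the token request and how to store tokens server-side (S2S OAuth issues no refresh token, so request a new access token when the current one expires)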
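
A minimal sketch of the token request and a server-side cache, assuming the token endpoint is `https://zoom.us/oauth/token`, client credentials go in a Basic auth header, and the response contains `access_token` and `expires_in` (seconds). `build_token_request`, `fetch_token`, `TokenCache`, and the 60-second margin are hypothetical choices.

```python
import base64
import json
import time
import urllib.parse
import urllib.request

TOKEN_URL = "https://zoom.us/oauth/token"  # assumed token endpoint


def build_token_request(account_id, client_id, client_secret):
    """Hypothetical helper: POST request for the account_credentials grant."""
    creds = base64.b64encode(f"{client_id}:{client_secret}".encode()).decode()
    body = urllib.parse.urlencode(
        {"grant_type": "account_credentials", "account_id": account_id}
    ).encode()
    headers = {
        "Authorization": f"Basic {creds}",
        "Content-Type": "application/x-www-form-urlencoded",
    }
    return urllib.request.Request(TOKEN_URL, data=body, headers=headers, method="POST")


def fetch_token(account_id, client_id, client_secret):
    """Send the request and return the parsed JSON response."""
    request = build_token_request(account_id, client_id, client_secret)
    with urllib.request.urlopen(request, timeout=10) as response:
        return json.load(response)


class TokenCache:
    """Hypothetical in-memory cache; requests a new token near expiry."""

    def __init__(self, fetch, margin_seconds=60):
        self._fetch = fetch  # zero-argument callable returning the token JSON
        self._margin = margin_seconds
        self._token = None
        self._expires_at = 0.0

    def get(self):
        if self._token is None or time.time() >= self._expires_at:
            data = self._fetch()
            self._token = data["access_token"]  # assumed response fields
            self._expires_at = time.time() + data["expires_in"] - self._margin
        return self._token
```

Usage: `TokenCache(lambda: fetch_token(account_id, client_id, client_secret)).get()`. Keep the client secret on the server; with several worker processes, a shared store is usually a better fit than this in-memory cache.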

## Webhooks

Common asks:
- verification: endpoint validation via CRC (challenge-response check) vs verifying each event's signature
- “Which event proves the user actually joined?”
- limiting events to a subset of users

Answer pattern:
- recommend event-driven architecture over polling
- show the endpoint validation and signature verification steps, plus typical pitfalls
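
Both checks can be sketched with HMAC-SHA256 keyed by the app's webhook secret token. The sketch assumes the `x-zm-request-timestamp` (Unix seconds) and `x-zm-signature` headers, a signed message of the form `v0:{timestamp}:{body}`, and an `endpoint.url_validation` event answered with `plainToken` and `encryptedToken`; confirm these against the current webhook docs. The function names and the 300-second replay window are hypothetical.

```python
import hashlib
import hmac
import time


def hmac_hex(secret, message):
    """Return the hex HMAC-SHA256 of message (bytes) keyed by secret (str)."""
    return hmac.new(secret.encode(), message, hashlib.sha256).hexdigest()


def verify_signature(secret, timestamp, raw_body, signature, max_age=300):
    """Hypothetical helper: check the signature header against the raw body."""
    try:
        age = abs(time.time() - int(timestamp))  # assumption: Unix seconds
    except ValueError:
        return False
    if age > max_age:
        return False  # reject stale requests to limit replay

    # Assumed message format: v0:{timestamp}:{body}
    message = f"v0:{timestamp}:".encode() + raw_body
    expected = "v0=" + hmac_hex(secret, message)
    # Constant-time comparison avoids leaking information through timing.
    return hmac.compare_digest(expected.encode(), signature.encode())


def crc_response(secret, event):
    """Hypothetical helper: JSON reply to an endpoint.url_validation event."""
    plain = event["payload"]["plainToken"]  # assumed field names
    return {"plainToken": plain, "encryptedToken": hmac_hex(secret, plain.encode())}
```

A typical pitfall is hashing re-serialized JSON: changed whitespace or key order produces a different digest, so pass the request body bytes exactly as received.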

## Recordings + Transcripts

Common asks:
- downloading recordings (authenticating to `download_url` and handling redirects)
- bulk downloads across an account or multiple users
- retrieving transcripts and checking when a transcript is available

Answer pattern:
- use webhooks to trigger downloads once a recording is ready
- follow redirects and keep the auth header on them (some HTTP clients drop it when the host changes)
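
A minimal sketch of the download step that follows redirects by hand so the auth header is set on each hop. It assumes `download_url` accepts a Bearer token and that only HTTPS hosts under `zoom.us` should receive it; adjust the allowlist if your redirects go elsewhere. `auth_headers`, `NoRedirect`, `download_recording`, and the hop limit are hypothetical.

```python
import shutil
import urllib.error
import urllib.parse
import urllib.request

REDIRECT_CODES = (301, 302, 303, 307, 308)


class NoRedirect(urllib.request.HTTPRedirectHandler):
    """Disable automatic redirects so they surface as HTTPError."""

    def redirect_request(self, req, fp, code, msg, headers, newurl):
        return None


def auth_headers(url, token):
    """Hypothetical helper: attach the token only for trusted HTTPS hosts."""
    parts = urllib.parse.urlsplit(url)
    host = parts.hostname or ""
    # Assumption: hosts that need the token are zoom.us or its subdomains.
    trusted = host == "zoom.us" or host.endswith(".zoom.us")
    if parts.scheme == "https" and trusted:
        return {"Authorization": f"Bearer {token}"}
    return {}


def download_recording(download_url, token, dest_path, max_hops=5):
    """Follow up to max_hops redirects and stream the file to dest_path."""
    opener = urllib.request.build_opener(NoRedirect)
    url = download_url
    for _ in range(max_hops + 1):
        request = urllib.request.Request(url, headers=auth_headers(url, token))
        try:
            with opener.open(request, timeout=60) as response:
                with open(dest_path, "wb") as out:
                    shutil.copyfileobj(response, out)
            return dest_path
        except urllib.error.HTTPError as err:
            location = err.headers.get("Location")
            if err.code not in REDIRECT_CODES or not location:
                raise  # a real error such as 401 or 404
            err.close()
            url = urllib.parse.urljoin(url, location)  # Location may be relative
    raise RuntimeError("too many redirects")
```

Checking the host on each hop keeps the header where it is needed without sending the token to an unrelated domain.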

