---
title: "Token + Scope Playbook (Invalid Access Token / Missing Scopes)"
---

# Token + Scope Playbook (Invalid Access Token / Missing Scopes)

This playbook covers the token-related REST API failures most commonly reported on the forum:

- `401` / `403`
- `"Invalid access token"`
- `"does not contain scopes"`
- `"Access token is expired"`
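
These symptoms can be routed to the step most likely to explain them. This is a rough triage sketch, assuming the error body is JSON with `code` and `message` fields; the `triage` helper is hypothetical and the mapping is only a starting point.

```python
from typing import Optional


def triage(status: int, body: dict) -> Optional[str]:
    """Hypothetical helper: map an error response to a playbook step."""
    # Assumption: the error body looks like {"code": ..., "message": ...}.
    message = str(body.get("message", "")).lower()

    # Check specific messages first: a scope error may also contain
    # the generic "invalid access token" text.
    if "does not contain scopes" in message:
        return "Step 3: scopes"
    if "access token is expired" in message:
        return "Step 4: expiry"
    if body.get("code") == 1001:
        return "Step 2: me keyword"
    if status in (401, 403) or "invalid access token" in message:
        return "Step 1: app type"
    return None  # Probably not a token or scope problem.
```

A generic `401` / `403` falls through to Step 1 because the app type determines how the remaining steps apply.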

## Step 1: Identify the OAuth App Type

- **Server-to-Server OAuth**: backend automation, no user consent screen
- **User OAuth (authorization_code / PKCE)**: per-user actions, user consent

Using the wrong app type is the #1 cause of “token works for endpoint A but not endpoint B”.
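
One quick way to tell the app types apart is the `grant_type` in the code that requests the token. The sketch below builds (but does not send) both requests. The token URL, the `account_credentials` grant, the parameter names, and HTTP Basic client authentication are assumptions to check against the current Zoom OAuth docs; the helper names are hypothetical.

```python
import base64
from typing import Optional
from urllib.parse import urlencode
from urllib.request import Request

# Assumption: token endpoint; verify against the Zoom OAuth docs.
TOKEN_URL = "https://zoom.us/oauth/token"


def s2s_params(account_id: str) -> dict:
    # Server-to-Server OAuth: account-level grant, no user consent involved.
    return {"grant_type": "account_credentials", "account_id": account_id}


def user_params(code: str, redirect_uri: str,
                code_verifier: Optional[str] = None) -> dict:
    # User OAuth: exchange the code returned after the user consents.
    params = {"grant_type": "authorization_code",
              "code": code, "redirect_uri": redirect_uri}
    if code_verifier:
        params["code_verifier"] = code_verifier  # Sent only when using PKCE.
    return params


def token_request(client_id: str, client_secret: str, params: dict) -> Request:
    # Assumption: client credentials go in an HTTP Basic header.
    basic = base64.b64encode(f"{client_id}:{client_secret}".encode()).decode()
    return Request(
        TOKEN_URL,
        data=urlencode(params).encode(),
        headers={"Authorization": f"Basic {basic}",
                 "Content-Type": "application/x-www-form-urlencoded"},
        method="POST",
    )
```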

## Step 2: Verify `me` Keyword Rules

- User OAuth: use `users/me/...`
- S2S OAuth: do **not** use `me` (pass a real `userId` or email address where required)

If `users/{id}` calls return `1001 user does not exist` or “invalid access token”, a mismatch between the app type and the use of `me` is often the reason.
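
A small guard can enforce these two rules before a request is sent. This minimal sketch applies them literally; `user_path` and the `"user"` / `"s2s"` labels are hypothetical names, and `meetings` is only an example resource.

```python
from typing import Optional
from urllib.parse import quote


def user_path(app_type: str, resource: str,
              user_id: Optional[str] = None) -> str:
    """Hypothetical helper: build a users/... path for the given app type."""
    if app_type == "user":
        # User OAuth: the token identifies the user, so use `me`.
        return f"users/me/{resource}"
    if app_type == "s2s":
        # S2S OAuth: require an explicit userId or email, never `me`.
        if not user_id or user_id == "me":
            raise ValueError("S2S OAuth needs a real userId or email")
        return f"users/{quote(user_id, safe='@')}/{resource}"
    raise ValueError(f"unknown app type: {app_type}")


print(user_path("user", "meetings"))                  # users/me/meetings
print(user_path("s2s", "meetings", "a@example.com"))  # users/a@example.com/meetings
```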

## Step 3: Confirm Scopes Match the Endpoint

If the error reports missing scopes (`"does not contain scopes"`), you must do both of the following:

1. enable the scopes in Marketplace for the app
2. obtain a **new** token (tokens won’t gain scopes retroactively)
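
To confirm the new token actually carries the scopes, compare what was granted with what the endpoint requires. This sketch assumes the token response includes a space-delimited `scope` string, as in standard OAuth 2.0; `missing_scopes` and the `example:*` scope names are hypothetical placeholders.

```python
from typing import Iterable, List


def missing_scopes(token_response: dict, required: Iterable[str]) -> List[str]:
    """Hypothetical helper: return required scopes the token was not granted."""
    # Assumption: `scope` is a space-delimited string in the token response.
    granted = set(token_response.get("scope", "").split())
    return sorted(set(required) - granted)


# Placeholder scopes: a token issued before `example:write` was enabled.
old_token = {"access_token": "redacted", "scope": "example:read"}
print(missing_scopes(old_token, ["example:read", "example:write"]))  # ['example:write']
```

If the list is still non-empty after enabling scopes, check whether a cached token issued before the change is still in use.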

## Step 4: Token Expiry and Refresh

- S2S OAuth access tokens expire quickly; refresh on the server and cache with a buffer.
- User OAuth: refresh tokens and retry on `code=201` “Access token is expired.”
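
Both patterns can be sketched with one cache. Here `fetch` is a hypothetical callable you supply (a new token request for S2S OAuth, a refresh-token exchange for User OAuth) and is assumed to return `access_token` and `expires_in` (seconds). The class and function names and the 300-second buffer are illustrative choices.

```python
import time
from typing import Callable, Optional


class TokenCache:
    """Hypothetical cache that renews a token shortly before it expires."""

    def __init__(self, fetch: Callable[[], dict], buffer_s: float = 300,
                 clock: Callable[[], float] = time.monotonic):
        self._fetch = fetch
        self._buffer_s = buffer_s  # Assumption: 5 minutes of headroom.
        self._clock = clock
        self._token: Optional[str] = None
        self._expires_at = 0.0

    def get(self) -> str:
        # Renew when empty or when inside the buffer window before expiry.
        if self._token is None or self._clock() >= self._expires_at - self._buffer_s:
            response = self._fetch()
            self._token = response["access_token"]
            self._expires_at = self._clock() + response["expires_in"]
        return self._token

    def invalidate(self) -> None:
        self._token = None


def is_expired(body: dict) -> bool:
    # Match the message as well as the code, in case the code differs.
    message = str(body.get("message", "")).lower()
    return body.get("code") == 201 or "access token is expired" in message


def call_with_retry(cache: TokenCache, call: Callable[[str], dict]) -> dict:
    """Run `call(token)`; on an expiry error, renew and retry exactly once."""
    body = call(cache.get())
    if is_expired(body):
        cache.invalidate()
        body = call(cache.get())
    return body
```

Retrying only once avoids a loop when the real cause is a scope or app type problem. For User OAuth, `fetch` should also persist any new refresh token the response returns.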

## Step 5: Confirm the Token’s Account/App

When tokens are created from multiple environments (dev/stage/prod) or accounts, it is easy to send a token that belongs to a different app or account than the one intended.

Ask for:

- the app type
- the account ID (human-readable)
- the exact endpoint being called
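
These details can be logged together without exposing the token itself. A minimal sketch, where `diagnostics` and its field names are hypothetical, and the short SHA-256 fingerprint is an added assumption that helps show whether two environments are sending the same token.

```python
import hashlib


def diagnostics(app_type: str, account_id: str, method: str,
                endpoint: str, access_token: str) -> dict:
    """Hypothetical helper: collect the details to ask for."""
    return {
        "app_type": app_type,
        "account_id": account_id,
        "endpoint": f"{method.upper()} {endpoint}",
        # Assumption: a truncated hash is enough to compare tokens across
        # environments; the raw token is never included in the output.
        "token_fingerprint": hashlib.sha256(access_token.encode()).hexdigest()[:8],
    }
```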

