# Rivet SDK 5-Minute Preflight Runbook

Run these checks before starting deep debugging.

## Skill Doc Standard Note

- The skill entrypoint is `SKILL.md`.
- This runbook is an operational convention (recommended), not a required skill file.
- SDK/API names can change between versions; validate them against the changelog and the TypeDoc reference before release.

## 1) Confirm Integration Surface

- Confirm this is a server-side Node.js integration that uses `@zoom/rivet`.
- Confirm which modules the app uses and what each one is responsible for (Chatbot, Team Chat, Meetings, Phone, Accounts, Users, Video SDK).
- Confirm whether the app needs event receiver mode, API-only mode, or both.
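
One way to make these answers explicit is to record them in a small manifest. This is a minimal sketch: the manifest shape, the mode labels (`receiver`, `api`, `both`), and `describeSurface` are hypothetical names for illustration, not part of `@zoom/rivet`.

```javascript
// Module names as listed in this runbook.
const KNOWN_MODULES = new Set([
  "Chatbot", "Team Chat", "Meetings", "Phone", "Accounts", "Users", "Video SDK",
]);
// Hypothetical labels for receiver mode, API-only mode, or both.
const MODES = new Set(["receiver", "api", "both"]);

// Hypothetical helper: validate the manifest and split modules by role.
function describeSurface(manifest) {
  const receivers = [];
  const apiCallers = [];
  for (const { name, mode } of manifest) {
    if (!KNOWN_MODULES.has(name)) throw new Error(`Unknown module: ${name}`);
    if (!MODES.has(mode)) throw new Error(`Unknown mode for ${name}: ${mode}`);
    if (mode !== "api") receivers.push(name); // "receiver" or "both"
    if (mode !== "receiver") apiCallers.push(name); // "api" or "both"
  }
  return { receivers, apiCallers };
}

const surface = describeSurface([
  { name: "Chatbot", mode: "both" },
  { name: "Users", mode: "api" },
]);
console.log(JSON.stringify(surface));
// {"receivers":["Chatbot"],"apiCallers":["Chatbot","Users"]}
```

Only the modules in `receivers` should need a webhook endpoint.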

## 2) Confirm Required Credentials

- `clientId` and `clientSecret` for each module's auth flow.
- `webhooksSecretToken` for webhook verification (required for receiver flows).
- `accountId` for Server-to-Server (S2S) OAuth modules.
- `redirectUri` and `stateStore` for User OAuth modules.
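
The rules above can be checked at startup so a missing value fails fast. This is a minimal sketch: `missingCredentials`, the `auth` labels (`"s2s"`, `"user"`), and the `receiver` flag are hypothetical. It reads `redirectUri` and `stateStore` from `installerOptions`, where the client options nest them.

```javascript
// Hypothetical helper: return the credential keys that are absent or empty.
// `redirectUri` and `stateStore` are nested under `installerOptions`.
function missingCredentials({ auth, receiver }, options) {
  const required = ["clientId", "clientSecret"]; // every auth flow
  if (receiver) required.push("webhooksSecretToken"); // receiver flows
  if (auth === "s2s") required.push("accountId");
  const absent = required.filter((key) => !options[key]);
  if (auth === "user") {
    const installer = options.installerOptions ?? {};
    for (const key of ["redirectUri", "stateStore"]) {
      if (!installer[key]) absent.push(`installerOptions.${key}`);
    }
  }
  return absent;
}

const missing = missingCredentials(
  { auth: "s2s", receiver: true },
  { clientId: "id", clientSecret: "secret" },
);
console.log(missing.join(", ")); // webhooksSecretToken, accountId
```

Returning key names rather than values keeps secrets out of the logs.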

## 3) Confirm Lifecycle Order

1. Instantiate module client(s) with auth/receiver options.
2. Register webhook listeners before any traffic can arrive.
3. Start the client server(s) and note the port each module binds to.
4. Make `/zoom/events` reachable by Zoom for each active receiver endpoint.
5. Execute API calls through `client.endpoints.*`.
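
Steps 1 to 3 can be sketched as a single boot function. `bootModules` and its spec fields (`name`, `port`, `createClient`, `listeners`) are hypothetical. The calls `client.webEventConsumer.event(...)` and `client.start()` are assumptions about the client surface; confirm them against TypeDoc for the installed version.

```javascript
// Hypothetical helper: create, wire, then start each module client in order.
async function bootModules(specs) {
  const clients = new Map();

  for (const { name, port, createClient, listeners } of specs) {
    // Step 1: the caller's factory builds the client with its auth/receiver options.
    const client = createClient({ port });

    // Step 2: attach listeners before any server is running.
    // Assumption: listeners are registered via `webEventConsumer.event`.
    for (const [eventName, handler] of Object.entries(listeners)) {
      client.webEventConsumer.event(eventName, handler);
    }
    clients.set(name, client);
  }

  // Step 3: start servers only after every module is wired, and log each port.
  // Assumption: `start()` returns a promise that resolves once the server is up.
  for (const { name, port } of specs) {
    await clients.get(name).start();
    console.log(`${name}: port ${port}, path /zoom/events`);
  }
  return clients;
}
```

The logged port and path pairs are what step 4 has to expose, and the returned map gives step 5 access to each `client.endpoints.*`.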

## 4) Confirm Event/State Handling

- Match event names exactly (`bot_notification`, `interactive_message_fields_editable`, etc.).
- Keep each module's webhook endpoint aligned with its Marketplace event subscription settings.
- Persist OAuth tokens and state for long-lived integrations.
- Keep event handlers idempotent so retried or duplicate deliveries are safe to receive.
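
One way to get idempotent handlers is to deduplicate on a key derived from the event. This is a minimal sketch: `idempotent` and `eventKey` are hypothetical helpers, and it assumes a retried delivery carries the same payload as the original.

```javascript
const { createHash } = require("node:crypto");

// Hypothetical key. Assumption: duplicate deliveries serialize to identical JSON.
const eventKey = (event) =>
  createHash("sha256").update(JSON.stringify(event)).digest("hex");

// Hypothetical wrapper: resolves to true if the handler ran, false if skipped.
function idempotent(handler, seen = new Set()) {
  return async (event) => {
    const key = eventKey(event);
    if (seen.has(key)) return false; // already handled or in progress
    seen.add(key); // claim the key before awaiting so concurrent copies are skipped
    try {
      await handler(event);
      return true;
    } catch (err) {
      seen.delete(key); // release the key so a later retry can run
      throw err;
    }
  };
}
```

The in-memory `Set` grows without bound and is lost on restart, so a long-lived or multi-instance deployment would likely need a shared store with expiry instead.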

## 5) Confirm Cleanup + Upgrade Posture

- Revalidate all module constructors and options on each upgrade.
- Keep compatibility shims when module/type names change.
- Review the changelog version by version, from the currently deployed version to the target version.
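
A compatibility shim for a renamed export can be as small as an ordered lookup. This is a minimal sketch: `resolveExport`, `NewClientName`, and `OldClientName` are hypothetical and do not describe an actual rename in `@zoom/rivet`.

```javascript
// Hypothetical shim: return the first export found, trying the newest name first.
function resolveExport(mod, candidates) {
  const found = candidates.find((name) => mod[name] !== undefined);
  if (found === undefined) {
    throw new Error(`None of these exports exist: ${candidates.join(", ")}`);
  }
  return mod[found];
}

// Stand-in for an older SDK module that only has the (hypothetical) old name.
const olderModule = { OldClientName: class OldClientName {} };

const Client = resolveExport(olderModule, ["NewClientName", "OldClientName"]);
console.log(Client.name); // OldClientName
```

The shim only covers names; constructor options still need to be revalidated on each upgrade.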

## 6) Quick Probes

- Each client starts and binds to its expected port.
- Webhook verification succeeds for subscribed events.
- One API call and one event callback complete successfully for each active module.
- The User OAuth install/callback flow works end to end, when applicable.
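
The port and webhook verification probes can be combined by sending a signed URL validation request to a running receiver. This is a minimal sketch for Node.js 18+ (global `fetch`): `probeWebhook` is hypothetical, and the `endpoint.url_validation` event, the `x-zm-*` headers, the `v0` HMAC-SHA256 signature format, and the seconds-based timestamp are assumptions to confirm against Zoom's webhook docs.

```javascript
const { createHmac, randomBytes } = require("node:crypto");

const hmacHex = (secret, message) =>
  createHmac("sha256", secret).update(message).digest("hex");

// Hypothetical probe: resolves to true if the receiver answers the challenge
// using the same `webhooksSecretToken`; rejects if the URL is unreachable.
async function probeWebhook(url, secret, fetchImpl = fetch) {
  const plainToken = randomBytes(16).toString("hex");
  // Assumption: shape of Zoom's URL validation event.
  const body = JSON.stringify({
    event: "endpoint.url_validation",
    event_ts: Date.now(),
    payload: { plainToken },
  });
  // Assumption: timestamp in seconds, signature over "v0:{timestamp}:{body}".
  const timestamp = String(Math.floor(Date.now() / 1000));
  const res = await fetchImpl(url, {
    method: "POST",
    headers: {
      "content-type": "application/json",
      "x-zm-request-timestamp": timestamp,
      "x-zm-signature": `v0=${hmacHex(secret, `v0:${timestamp}:${body}`)}`,
    },
    body,
  });
  if (!res.ok) return false;
  // Assumption: the reply echoes plainToken and adds its HMAC as encryptedToken.
  const reply = await res.json();
  return (
    reply.plainToken === plainToken &&
    reply.encryptedToken === hmacHex(secret, plainToken)
  );
}
```

Running it first against the local port and then against the public URL helps separate a token mismatch from a routing problem.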

## 7) Fast Decision Tree

- API works but events fail -> wrong endpoint URL, port, or path (`/zoom/events`), or wrong `webhooksSecretToken`.
- OAuth install fails -> redirect URI or state store mismatch, or unsupported receiver mode.
- Multi-module collisions -> duplicate ports, or shared env keys mapped to the wrong module.
- Lambda flow fails -> receiver type mismatch or missing `webhooksSecretToken`.
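
The multi-module branch can be checked mechanically by listing every value that more than one module claims. This is a minimal sketch: `findShared`, the config shape, the ports, and the env key names are all hypothetical.

```javascript
// Hypothetical helper: return [value, moduleNames] pairs used by 2+ modules.
function findShared(modules, valuesOf) {
  const owners = new Map();
  for (const mod of modules) {
    for (const value of valuesOf(mod)) {
      owners.set(value, [...(owners.get(value) ?? []), mod.name]);
    }
  }
  return [...owners].filter(([, names]) => names.length > 1);
}

// Hypothetical module config with a deliberate port and env key overlap.
const modules = [
  { name: "chatbot", port: 8080, envKeys: ["CLIENT_ID", "BOT_SECRET"] },
  { name: "teamchat", port: 8080, envKeys: ["CLIENT_ID", "CHAT_SECRET"] },
  { name: "meetings", port: 8082, envKeys: ["MEETINGS_ID"] },
];

const sharedPorts = findShared(modules, (m) => [m.port]);
const sharedKeys = findShared(modules, (m) => m.envKeys);
console.log(JSON.stringify(sharedPorts)); // [[8080,["chatbot","teamchat"]]]
console.log(JSON.stringify(sharedKeys)); // [["CLIENT_ID",["chatbot","teamchat"]]]
```

A shared port is a collision when each module starts its own server; a shared env key may be intentional, so treat it as a prompt to check the mapping.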

## 8) Source Checkpoints

### Official docs

- https://developers.zoom.us/docs/rivet/
- https://developers.zoom.us/docs/rivet/javascript/
- https://zoom.github.io/rivet-javascript/

### Raw docs in repo

- `tools/zoom-crawler/raw-docs/developers.zoom.us/docs/rivet/`
- `tools/zoom-crawler/raw-docs/zoom.github.io/rivet-javascript/`
