---
name: rivet-sdk
description: "Reference skill for Zoom Rivet SDK. Use after routing to a Rivet-based server workflow when implementing auth handling, webhook consumers, API wrappers, multi-module composition, or Lambda receiver patterns."
user-invocable: false
triggers:
  - "rivet"
  - "zoom rivet"
  - "@zoom/rivet"
  - "rivet javascript"
  - "rivet sdk"
  - "rivet webhook"
  - "rivet oauth"
  - "rivet lambda"
  - "rivet team chat"
  - "rivet chatbot"
---

# Zoom Rivet SDK

Background reference and implementation guidance for Zoom Rivet, a server-side JavaScript and TypeScript framework for Zoom integrations. It covers:
- OAuth and token handling
- Webhook event consumption
- Typed REST API endpoint wrappers
- Multi-module server composition

Official docs:
- https://developers.zoom.us/docs/rivet/
- https://developers.zoom.us/docs/rivet/javascript/
- https://zoom.github.io/rivet-javascript/

Reference samples:
- https://github.com/zoom/rivet-javascript-sample
- https://github.com/zoom/isv-rivet-starter
- https://github.com/zoom/Rivet-Server-Sample
- https://github.com/zoom/rivet-javascript

## Routing Guardrail

- Rivet SDK is a Node.js framework that bundles Zoom auth handling, webhook receivers, and typed API wrappers.
- Rivet is recommended for faster server-side scaffolding, but it is not mandatory.
- At planning start, confirm preference:
  - `Do you want Rivet SDK, or direct OAuth + REST without Rivet?`
- Use Rivet when the user wants a Node.js server that combines Zoom auth, webhooks, and API calls with minimal glue code.
- If the user only needs direct API calls from an existing backend, chain with [../rest-api/SKILL.md](../rest-api/SKILL.md).
- If the user is focused on Zoom Team Chat app card or command behavior, chain with [../team-chat/SKILL.md](../team-chat/SKILL.md).
- If the user needs to embed a client SDK (Meeting SDK or Video SDK client runtime), route to [../meeting-sdk/SKILL.md](../meeting-sdk/SKILL.md) or [../video-sdk/SKILL.md](../video-sdk/SKILL.md).
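
The routing rules above can be sketched as a small decision function. The `chooseSkills` name, its input flags, and the precedence given to SDK embedding are assumptions for illustration; the returned strings mirror the skill folder names linked in this section.

```javascript
// Hypothetical helper: maps the user's stated needs to skill folder names.
// Assumption: embedSdk is "meeting", "video", or null; the other flags are booleans.
function chooseSkills({ embedSdk = null, wantsRivet = false, teamChatUx = false } = {}) {
  // Assumption: a client embed request takes precedence and routes away from Rivet.
  if (embedSdk === "meeting") return ["meeting-sdk"];
  if (embedSdk === "video") return ["video-sdk"];

  // Rivet is optional, so fall back to direct REST guidance when it is not wanted.
  const skills = [wantsRivet ? "rivet-sdk" : "rest-api"];

  // Team Chat card and command behavior is chained on top of the server choice.
  if (teamChatUx) skills.push("team-chat");
  return skills;
}

console.log(chooseSkills({ wantsRivet: true, teamChatUx: true }));
```

Set `wantsRivet` from the user's answer to the planning question rather than inferring it.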

## Quick Links

Start here:
1. [concepts/architecture-and-lifecycle.md](concepts/architecture-and-lifecycle.md)
2. [scenarios/high-level-scenarios.md](scenarios/high-level-scenarios.md)
3. [examples/getting-started-pattern.md](examples/getting-started-pattern.md)
4. [examples/multi-client-pattern.md](examples/multi-client-pattern.md)
5. [references/rivet-reference-map.md](references/rivet-reference-map.md)
6. [references/versioning-and-compatibility.md](references/versioning-and-compatibility.md)
7. [references/samples-validation.md](references/samples-validation.md)
8. [references/source-map.md](references/source-map.md)
9. [references/environment-variables.md](references/environment-variables.md)
10. [troubleshooting/common-issues.md](troubleshooting/common-issues.md)
11. [RUNBOOK.md](RUNBOOK.md)
12. [rivet-sdk.md](rivet-sdk.md)

## Common Lifecycle Pattern

1. Choose the modules and an auth model for each (Client Credentials, User OAuth, Server-to-Server (S2S) OAuth, Video SDK JWT).
2. Instantiate each client with its credentials, webhook secret, and per-module port.
3. Register event handlers (`webEventConsumer.event(...)` or shortcuts).
4. Implement API calls through `client.endpoints.*`.
5. Start receiver(s) and expose webhook endpoint(s) (`/zoom/events`) to Zoom.
6. Persist tokens/state for OAuth workloads and enforce signature verification.
7. Monitor module-specific failures, rotate secrets, and update Rivet versions in step with the changelog.
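
A minimal sketch of the instantiate, register, and start steps, assuming each module supplies its own client factory. `webEventConsumer.event(...)` comes from the list above; `startModules`, `createClient`, the `webhooksSecretToken` and `port` option names, the `start()` method, and the sample event name are assumptions to check against the Rivet docs. A stub stands in for a real Rivet client so the sketch runs on its own.

```javascript
// Hypothetical helper: validates module config, registers handlers, starts receivers.
async function startModules(modules) {
  const usedPorts = new Set();
  for (const { name, options } of modules) {
    // Assumed option name. Without a secret, webhook signatures cannot be checked.
    if (!options.webhooksSecretToken) {
      throw new Error(`${name}: missing webhook secret`);
    }
    // Each module listens on its own port, so reject duplicates before starting.
    if (usedPorts.has(options.port)) {
      throw new Error(`${name}: port ${options.port} is already assigned`);
    }
    usedPorts.add(options.port);
  }

  const clients = {};
  for (const { name, options, createClient, handlers = {} } of modules) {
    const client = createClient(options);
    for (const [eventName, handler] of Object.entries(handlers)) {
      // Pass the client along so handlers can call client.endpoints.*.
      client.webEventConsumer.event(eventName, (event) => handler(event, client));
    }
    await client.start(); // Assumed method name for starting the receiver.
    clients[name] = client;
  }
  return clients;
}

// Stub factory for illustration only; swap in a real Rivet module client.
const createStubClient = (options) => ({
  webEventConsumer: { event: (name) => console.log(`registered ${name}`) },
  start: async () => console.log(`started on port ${options.port}`),
});

startModules([
  {
    name: "meetings",
    options: { webhooksSecretToken: "placeholder-secret", port: 8080 },
    createClient: createStubClient,
    handlers: { "meeting.started": (event) => console.log(event) }, // Sample event.
  },
]).catch(console.error);
```

Validating every module before starting any receiver keeps a config mistake from leaving the process half started, and registering handlers before `start()` means early events already have a consumer.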

## High-Level Scenarios

- Team Chat slash-command bot that enriches its responses with Team Chat API data.
- Multi-module backend (Users + Meetings + Team Chat + Phone) sharing one process.
- Video SDK telemetry backend using the `videosdk` module's event stream and API endpoints.
- ISV orchestration layer with tenant-aware token storage and per-module webhooks.
- AWS Lambda webhook processor with Rivet `AwsLambdaReceiver`.

See [scenarios/high-level-scenarios.md](scenarios/high-level-scenarios.md) for details.
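
For the ISV scenario, tenant-aware token storage mostly means keying tokens by tenant and module so one tenant's credentials are never served to another. One way to sketch that, assuming an in-memory map and a 60-second expiry margin: `TenantTokenStore` and its methods are hypothetical and do not implement Rivet's own token store interface.

```javascript
// Hypothetical in-memory store; not a Rivet class or interface.
class TenantTokenStore {
  #tokens = new Map();

  // `now` is injectable for testing. The 60-second margin is an assumption.
  constructor(now = () => Date.now(), marginMs = 60000) {
    this.now = now;
    this.marginMs = marginMs;
  }

  // JSON encoding keeps ("a:b", "c") and ("a", "b:c") from sharing a key.
  #key(tenantId, moduleName) {
    return JSON.stringify([tenantId, moduleName]);
  }

  save(tenantId, moduleName, accessToken, expiresInSeconds) {
    const expiresAt = this.now() + expiresInSeconds * 1000;
    this.#tokens.set(this.#key(tenantId, moduleName), { accessToken, expiresAt });
  }

  // Returns null when the token is missing or within the margin of expiring,
  // which signals the caller to obtain a new one.
  get(tenantId, moduleName) {
    const entry = this.#tokens.get(this.#key(tenantId, moduleName));
    if (!entry || this.now() >= entry.expiresAt - this.marginMs) return null;
    return entry.accessToken;
  }
}

const tokenStore = new TenantTokenStore();
tokenStore.save("tenant-a", "meetings", "example-token", 3600);
console.log(tokenStore.get("tenant-b", "meetings")); // prints null
```

An in-memory map is lost on restart, so a production store would keep the same keying on top of durable, encrypted storage.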

## Chaining

- OAuth architecture and grant selection: [../oauth/SKILL.md](../oauth/SKILL.md)
- API endpoint semantics and request payload details: [../rest-api/SKILL.md](../rest-api/SKILL.md)
- Team Chat app cards, command and bot UX: [../team-chat/SKILL.md](../team-chat/SKILL.md)
- Video SDK API-specific behavior and BYOS context: [../video-sdk/SKILL.md](../video-sdk/SKILL.md)

## Environment Variables

- See [references/environment-variables.md](references/environment-variables.md) for standardized `.env` keys and where to find each value.
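
A small startup check can report every missing key at once instead of failing on the first API call. This is a sketch: `requireEnv` and the `EXAMPLE_*` key names are placeholders, so substitute the standardized keys from the reference file.

```javascript
// Hypothetical helper: returns the requested values or throws listing all gaps.
function requireEnv(keys, env = process.env) {
  // Treat unset, empty, and whitespace-only values as missing.
  const missing = keys.filter((key) => !env[key] || env[key].trim() === "");
  if (missing.length > 0) {
    // Report key names only so secret values never reach the logs.
    throw new Error(`Missing environment variables: ${missing.join(", ")}`);
  }
  return Object.fromEntries(keys.map((key) => [key, env[key]]));
}

// Placeholder key names and values; omit the second argument to read process.env.
const config = requireEnv(["EXAMPLE_CLIENT_ID", "EXAMPLE_CLIENT_SECRET"], {
  EXAMPLE_CLIENT_ID: "id",
  EXAMPLE_CLIENT_SECRET: "secret",
});
console.log(Object.keys(config));
```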

## Operations

- [RUNBOOK.md](RUNBOOK.md) - 5-minute preflight and debugging checklist.
