# Rivet Architecture and Lifecycle

## What Rivet Provides

Each Rivet module client combines three concerns:
- Auth/token orchestration
- Webhook receiver + event dispatch
- Typed REST API endpoint wrappers

## Architecture Model

```text
+--------------------+        +------------------------------+
| Zoom Marketplace   |        | Your Rivet App               |
| App Config         |        | (Node.js/TypeScript)         |
+----------+---------+        +---------------+--------------+
           |                                  |
           | OAuth install / token exchange   |
           |--------------------------------->|
           |                                  |
           | Webhooks (POST /zoom/events)     |
           |--------------------------------->|
           |                                  v
           |                        +------------------------+
           |                        | Rivet Module Clients   |
           |                        | - ChatbotClient        |
           |                        | - TeamChatClient       |
           |                        | - Meetings*Client      |
           |                        | - Users*Client         |
           |                        | - Phone*Client         |
           |                        | - VideoSdkClient       |
           |                        +-----+------------+-----+
           |                              |            |
           |                              |            +--> webEventConsumer
           |                              |
           |                              +--> endpoints.* (REST wrappers)
           |                                           |
           |                                           v
           |                                  +------------------+
           +--------------------------------> | Zoom APIs        |
                                              +------------------+
```
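
The two branches under the module clients (inbound events through `webEventConsumer`, outbound calls through `endpoints.*`) can be modeled with a minimal sketch. This is not Rivet's implementation: `ModuleClient`, `WebEventConsumer`, `dispatch`, `getUser`, `Transport`, and the token value are hypothetical, and the event name and API path are only examples.

```typescript
// Hypothetical model of a module client; not Rivet's real classes.
type ZoomEvent = { event: string; payload: unknown };
type Handler = (e: ZoomEvent) => void;
// Hypothetical stand-in for the HTTP layer that talks to the Zoom APIs.
type Transport = (path: string, token: string) => void;

class WebEventConsumer {
  private handlers = new Map<string, Handler[]>();

  // Register a handler for one event name.
  event(eventName: string, handler: Handler): void {
    this.handlers.set(eventName, [...(this.handlers.get(eventName) ?? []), handler]);
  }

  // Run every handler registered for the event and return how many ran.
  dispatch(e: ZoomEvent): number {
    const matched = this.handlers.get(e.event) ?? [];
    matched.forEach((handler) => handler(e));
    return matched.length;
  }
}

class ModuleClient {
  readonly webEventConsumer = new WebEventConsumer();
  readonly endpoints: { getUser(id: string): void };

  constructor(getToken: () => string, transport: Transport) {
    // Each endpoint wrapper attaches a token, so callers never handle auth.
    this.endpoints = {
      getUser: (id) => transport(`/users/${id}`, getToken()),
    };
  }
}

// Record outbound calls instead of sending real HTTP requests.
const calls: string[] = [];
const client = new ModuleClient(
  () => "example-token",
  (path, token) => {
    calls.push(`GET ${path} Bearer ${token}`);
  },
);

// An inbound event triggers an outbound API call on the same client.
client.webEventConsumer.event("meeting.started", () => client.endpoints.getUser("me"));
const handled = client.webEventConsumer.dispatch({ event: "meeting.started", payload: {} });
console.log(handled, calls);
```

Keeping both sides on one client lets an event handler call a REST wrapper without managing tokens itself.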

## Lifecycle Workflow

1. Select module(s):
   - Example: `ChatbotClient` + `TeamChatClient` for a bot with channel lookup
   - Example: `UsersS2SAuthClient` + `MeetingsS2SAuthClient` for admin automation

2. Pick the auth model for each module:
   - Chatbot: Client Credentials
   - Team Chat/Meetings/Phone/Accounts/Users: User OAuth or Server-to-Server (S2S) OAuth
   - Video SDK: JWT auth for the Video SDK API

3. Configure client options:
   - Required: `clientId`, `clientSecret`
   - Often required: `webhooksSecretToken`
   - Conditional: `accountId`, `installerOptions`, `receiver`, `port`, `tokenStore`

4. Register listeners:
   - Generic: `webEventConsumer.event("event_name", handler)`
   - Shortcuts where available: `onSlashCommand`, `onButtonClick`, `onChannelMessagePosted`

5. Start server(s):
   - `await client.start()` starts the receiver and resolves to its server (with its address) or handler
   - For multi-module apps, assign each module a unique port

6. Wire Marketplace subscriptions:
   - Each endpoint URL must target the matching module's receiver port
   - The endpoint path should include `/zoom/events`

7. Process API calls and events:
   - Make API calls via `client.endpoints.*`
   - Run event-driven actions in callback handlers

8. Operate and upgrade:
   - Persist OAuth tokens/state so they survive restarts
   - Review the changelog and TypeDoc reference when upgrading versions
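
Steps 2 and 3 can be combined into a small preflight check that reports missing options before a client is constructed. This is a sketch under assumptions: `AuthModel`, `EXTRA_OPTIONS`, and `missingOptions` are hypothetical names, and the mapping of `accountId` to S2S OAuth and `installerOptions` to User OAuth should be confirmed against the TypeDoc for your version.

```typescript
// Hypothetical labels for the auth models in step 2.
type AuthModel = "clientCredentials" | "userOAuth" | "s2sOAuth" | "jwt";

// Assumption: which conditional option each auth model needs.
const EXTRA_OPTIONS: Record<AuthModel, string[]> = {
  clientCredentials: [],
  userOAuth: ["installerOptions"],
  s2sOAuth: ["accountId"],
  jwt: [],
};

// Return the option names that are absent or set to an empty string.
function missingOptions(
  auth: AuthModel,
  options: Record<string, unknown>,
  receivesWebhooks: boolean,
): string[] {
  const required = ["clientId", "clientSecret", ...EXTRA_OPTIONS[auth]];
  // Assumption: the secret token is needed whenever the module receives webhooks.
  if (receivesWebhooks) required.push("webhooksSecretToken");
  return required.filter((key) => options[key] === undefined || options[key] === "");
}

const missing = missingOptions("s2sOAuth", { clientId: "id", clientSecret: "secret" }, true);
console.log(missing); // logs accountId and webhooksSecretToken
```

Failing on a non-empty result at boot surfaces configuration gaps before the first webhook or API call.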
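
Step 8 matters because a User OAuth token held only in memory is lost on restart, which can force a new install. The sketch here illustrates that reasoning only: `StoredToken`, `PersistentTokenStore`, and `nextAuthStep` are hypothetical and do not reflect Rivet's `tokenStore` interface, and a `Map` stands in for durable storage such as a database.

```typescript
// Hypothetical token shape; not Rivet's tokenStore contract.
type StoredToken = { accessToken: string; refreshToken: string; expiresAtMs: number };

class PersistentTokenStore {
  private readonly backend: Map<string, string>;

  // Assumption: the backend outlives the process (a Map stands in for it here).
  constructor(backend: Map<string, string>) {
    this.backend = backend;
  }

  save(key: string, token: StoredToken): void {
    this.backend.set(key, JSON.stringify(token));
  }

  load(key: string): StoredToken | undefined {
    const raw = this.backend.get(key);
    return raw === undefined ? undefined : (JSON.parse(raw) as StoredToken);
  }
}

// Decide what the app must do at startup given the stored token.
function nextAuthStep(
  token: StoredToken | undefined,
  nowMs: number,
): "install" | "refresh" | "reuse" {
  if (token === undefined) return "install";
  return nowMs >= token.expiresAtMs ? "refresh" : "reuse";
}

const durable = new Map<string, string>();
new PersistentTokenStore(durable).save("user-1", {
  accessToken: "a",
  refreshToken: "r",
  expiresAtMs: 1000,
});

// A new store instance over the same backend simulates a restart.
const afterRestart = new PersistentTokenStore(durable);
console.log(nextAuthStep(afterRestart.load("user-1"), 2000)); // prints "refresh"
```

A production store would typically be asynchronous and encrypt tokens at rest.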

## Why Multi-Client Port Strategy Matters

In sample patterns, each module runs its own receiver port. If multiple modules share one port by mistake, webhook routing and verification behavior can break in non-obvious ways.
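
One way to catch this early is to derive every subscription URL from a single port map and reject duplicates. A minimal sketch, assuming each port is exposed directly over HTTPS on one host; `ModuleConfig`, `webhookUrls`, the host name, and the port numbers are hypothetical.

```typescript
// Hypothetical per-module settings.
type ModuleConfig = { name: string; port: number };

// Build one /zoom/events URL per module and throw if two modules share a port.
function webhookUrls(host: string, modules: ModuleConfig[]): Record<string, string> {
  const ownerByPort = new Map<number, string>();
  const urls: Record<string, string> = {};
  for (const { name, port } of modules) {
    const owner = ownerByPort.get(port);
    if (owner !== undefined) {
      throw new Error(`Port ${port} is used by both ${owner} and ${name}`);
    }
    ownerByPort.set(port, name);
    // Assumption: the public URL exposes the receiver port directly.
    urls[name] = `https://${host}:${port}/zoom/events`;
  }
  return urls;
}

// Hypothetical host and ports.
const subscriptionUrls = webhookUrls("example.com", [
  { name: "ChatbotClient", port: 4001 },
  { name: "TeamChatClient", port: 4002 },
]);
console.log(subscriptionUrls["TeamChatClient"]); // prints "https://example.com:4002/zoom/events"
```

Behind a tunnel or reverse proxy the public URLs will differ, but each one still needs to forward to a distinct receiver port.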
