# Getting Started Pattern (Single Module)

This pattern shows a minimal Rivet bootstrap for Team Chat with OAuth installation support.

```javascript
import { TeamChatClient } from "@zoom/rivet/teamchat";

(async () => {
  const teamchatClient = new TeamChatClient({
    clientId: process.env.RIVET_CLIENT_ID,
    clientSecret: process.env.RIVET_CLIENT_SECRET,
    webhooksSecretToken: process.env.RIVET_WEBHOOK_SECRET_TOKEN,
    installerOptions: {
      redirectUri: process.env.RIVET_REDIRECT_URI,
      stateStore: process.env.RIVET_STATE_STORE_SECRET,
    },
    port: Number(process.env.RIVET_PORT || 8080),
  });

  teamchatClient.webEventConsumer.event("chat_message.sent", ({ payload }) => {
    console.log("event", payload);
  });

  const server = await teamchatClient.start();
  console.log("rivet server", server.address());
})();
```
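
The bootstrap above passes `undefined` for any `RIVET_*` variable that is not set. A minimal sketch of failing fast instead follows. It assumes every variable except `RIVET_PORT` is required for your app; `loadRivetOptions` is a hypothetical helper, not part of `@zoom/rivet`.

```javascript
// Hypothetical helper (not part of @zoom/rivet): builds client options from env vars.
function loadRivetOptions(env) {
  // Assumption: all of these are required; RIVET_PORT is optional.
  const required = [
    "RIVET_CLIENT_ID",
    "RIVET_CLIENT_SECRET",
    "RIVET_WEBHOOK_SECRET_TOKEN",
    "RIVET_REDIRECT_URI",
    "RIVET_STATE_STORE_SECRET",
  ];

  // Treat unset and empty values alike, and report them all at once.
  const missing = required.filter((name) => !env[name]);
  if (missing.length > 0) {
    throw new Error(`Missing environment variables: ${missing.join(", ")}`);
  }

  // Reject non-numeric or out-of-range ports.
  const port = Number(env.RIVET_PORT || 8080);
  if (!Number.isInteger(port) || port < 1 || port > 65535) {
    throw new Error(`Invalid RIVET_PORT: ${env.RIVET_PORT}`);
  }

  return {
    clientId: env.RIVET_CLIENT_ID,
    clientSecret: env.RIVET_CLIENT_SECRET,
    webhooksSecretToken: env.RIVET_WEBHOOK_SECRET_TOKEN,
    installerOptions: {
      redirectUri: env.RIVET_REDIRECT_URI,
      stateStore: env.RIVET_STATE_STORE_SECRET,
    },
    port,
  };
}
```

Use it as `new TeamChatClient(loadRivetOptions(process.env))`. Taking `env` as a parameter keeps the helper testable without modifying `process.env`.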

## Required Marketplace Wiring

- Add your endpoint URL, including the `/zoom/events` suffix, to the app's event subscription.
- Ensure the OAuth redirect URI registered in Marketplace exactly matches `installerOptions.redirectUri` combined with the callback path.
- Include every scope required by the `endpoints.*` calls your app makes.
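
The wiring above can be sketched as a small preflight check that derives the event endpoint URL to register and lists any missing scopes. Both helpers are hypothetical, and the host and scope names are placeholders.

```javascript
// Hypothetical helper: derives the event endpoint URL to register in Marketplace.
function marketplaceUrls(publicBaseUrl) {
  return {
    eventEndpoint: new URL("/zoom/events", publicBaseUrl).toString(),
  };
}

// Hypothetical helper: returns required scopes absent from the configured list.
function findMissingScopes(required, configured) {
  const configuredSet = new Set(configured);
  return required.filter((scope) => !configuredSet.has(scope));
}

// Placeholder host and scope names.
const urls = marketplaceUrls("https://example.com");
console.log(urls.eventEndpoint); // https://example.com/zoom/events
console.log(findMissingScopes(["scope:a", "scope:b"], ["scope:a"])); // [ 'scope:b' ]
```

A path with a leading `/` replaces any path already on the base URL, so adjust the join if your app is served under a prefix.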

## Common Extension

Call the API through the typed wrappers on `teamchatClient.endpoints`:

```javascript
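// Run inside the async bootstrap function, where teamchatClient is in scope.
// "me" refers to the user who authorized the app.
const channels = await teamchatClient.endpoints.chatChannels.listUsersChannels({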
  path: { userId: "me" },
});
```
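
A single call may return only one page of results. The following sketch collects every page. It assumes the wrapper accepts `query.next_page_token` and resolves to an object with `data.channels` and `data.next_page_token`; check these names against the types in your Rivet version. `listAllChannels` is a hypothetical helper.

```javascript
// Hypothetical helper: follows page tokens until none is returned.
async function listAllChannels(client, userId = "me") {
  const allChannels = [];
  let nextPageToken;

  do {
    const response = await client.endpoints.chatChannels.listUsersChannels({
      path: { userId },
      // Assumption: the page token is sent as query.next_page_token.
      query: nextPageToken ? { next_page_token: nextPageToken } : {},
    });

    // Assumption: results live under response.data.
    allChannels.push(...(response.data?.channels ?? []));
    nextPageToken = response.data?.next_page_token;
  } while (nextPageToken); // An empty or missing token ends the loop.

  return allChannels;
}
```

Call it as `await listAllChannels(teamchatClient)`. Passing the client as an argument makes it easy to substitute a stub in tests.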
