# Multi-Client Pattern (Two Modules, Two Ports)

Use this pattern when one app handles chatbot slash commands and also looks up data through the Team Chat API. Each client listens on its own port.

```javascript
import { ChatbotClient } from "@zoom/rivet/chatbot";
import { TeamChatClient } from "@zoom/rivet/teamchat";

const CHATBOT_PORT = Number(process.env.RIVET_CHATBOT_PORT || 4001);
const TEAMCHAT_PORT = Number(process.env.RIVET_TEAMCHAT_PORT || 4002);

(async () => {
  const chatbotClient = new ChatbotClient({
    clientId: process.env.RIVET_CLIENT_ID,
    clientSecret: process.env.RIVET_CLIENT_SECRET,
    webhooksSecretToken: process.env.RIVET_WEBHOOK_SECRET_TOKEN,
    port: CHATBOT_PORT,
  });

  const teamchatClient = new TeamChatClient({
    clientId: process.env.RIVET_CLIENT_ID,
    clientSecret: process.env.RIVET_CLIENT_SECRET,
    webhooksSecretToken: process.env.RIVET_WEBHOOK_SECRET_TOKEN,
    installerOptions: {
      redirectUri: process.env.RIVET_REDIRECT_URI,
      stateStore: process.env.RIVET_STATE_STORE_SECRET,
    },
    port: TEAMCHAT_PORT,
  });

  chatbotClient.webEventConsumer.onSlashCommand("help", async ({ say }) => {
    await say("Rivet bot ready.");
  });

  chatbotClient.webEventConsumer.onSlashCommand("channels", async ({ say, payload }) => {
    const result = await teamchatClient.endpoints.chatChannels.listUsersChannels({
      path: { userId: payload.userId },
    });

    const names = (result.data?.channels || []).map((x) => x.name).join(", ");
    await say(`Channels: ${names || "none"}`);
  });

  await teamchatClient.start();
  await chatbotClient.start();
})();
```

## Operational Notes

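- Point the chatbot event subscription at the endpoint served on `CHATBOT_PORT`.
- Complete the Team Chat OAuth install flow against `TEAMCHAT_PORT` before using the `channels` command, which calls the Team Chat API.
- Give each client a unique port, and state both ports explicitly in documentation and deployment configs.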
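
The unique-port rule can be checked before either client is constructed. This is a minimal sketch: `parsePort` and `resolvePorts` are hypothetical helpers, not part of `@zoom/rivet`, while the variable names and the 4001/4002 defaults come from the pattern above.

```javascript
// Hypothetical helper (not part of @zoom/rivet): parse and range-check one port.
function parsePort(name, raw, fallback) {
  // An unset or empty variable uses the fallback, matching the `||` defaults above.
  const port = Number(raw || fallback);
  if (!Number.isInteger(port) || port < 1 || port > 65535) {
    throw new Error(`${name} must be an integer from 1 to 65535, got "${raw}"`);
  }
  return port;
}

// Hypothetical helper: resolve both ports and reject a collision.
function resolvePorts(env) {
  const chatbot = parsePort("RIVET_CHATBOT_PORT", env.RIVET_CHATBOT_PORT, 4001);
  const teamchat = parsePort("RIVET_TEAMCHAT_PORT", env.RIVET_TEAMCHAT_PORT, 4002);
  if (chatbot === teamchat) {
    throw new Error(`Chatbot and Team Chat ports must differ (both are ${chatbot})`);
  }
  return { chatbot, teamchat };
}

// With no overrides, the defaults apply.
console.log(resolvePorts({})); // { chatbot: 4001, teamchat: 4002 }
```

In the app, `resolvePorts(process.env)` could supply `CHATBOT_PORT` and `TEAMCHAT_PORT`. A typo such as `RIVET_CHATBOT_PORT=40o1` then fails with a named error instead of passing `NaN` to a client.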
