# Rivet SDK Environment Variables

Standardized `.env` keys for Rivet-based integrations.

## Core Keys

| Key | Required | Description | Where to find it |
|-----|----------|-------------|------------------|
| `RIVET_CLIENT_ID` | Yes | OAuth or product client ID used by the module | Zoom App Marketplace -> your app -> Basic Information -> Client ID |
| `RIVET_CLIENT_SECRET` | Yes | OAuth or product client secret used by the module | Zoom App Marketplace -> your app -> Basic Information -> Client Secret |
| `RIVET_WEBHOOK_SECRET_TOKEN` | Receiver flows | Secret used to verify webhook requests | Zoom App Marketplace -> Feature / Event Subscriptions / Access page -> Secret Token |
| `RIVET_ACCOUNT_ID` | S2S only | Account ID for Server-to-Server OAuth module clients | Zoom App Marketplace -> Server-to-Server OAuth app -> App Credentials |
| `RIVET_REDIRECT_URI` | User OAuth only | Redirect URI for the install/callback flow | Zoom App Marketplace -> OAuth settings -> Redirect URL |
| `RIVET_STATE_STORE_SECRET` | User OAuth only | Signing secret for the state store | Generated by you (store it in a secret manager) |
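
The Required column depends on which flows an app uses, so a startup check can report missing keys early. The following is a minimal sketch of such a check. The flow names, `Env`, and `missingKeys` are hypothetical helpers, not part of the Rivet API.

```typescript
type Env = Record<string, string | undefined>;

// Hypothetical flow names that mirror the "Required" column.
type Flow = "receiver" | "s2s" | "userOAuth";

// Keys marked "Yes" are needed for every flow.
const ALWAYS_REQUIRED = ["RIVET_CLIENT_ID", "RIVET_CLIENT_SECRET"];

// Additional keys needed by each flow.
const FLOW_KEYS: Record<Flow, string[]> = {
  receiver: ["RIVET_WEBHOOK_SECRET_TOKEN"],
  s2s: ["RIVET_ACCOUNT_ID"],
  userOAuth: ["RIVET_REDIRECT_URI", "RIVET_STATE_STORE_SECRET"],
};

// Hypothetical helper: returns required keys that are unset or blank.
function missingKeys(env: Env, flows: Flow[]): string[] {
  const required = [...ALWAYS_REQUIRED];
  for (const flow of flows) {
    required.push(...FLOW_KEYS[flow]);
  }
  return required.filter((key) => !env[key]?.trim());
}
```

For example, a Server-to-Server app that also receives webhooks could call `missingKeys(process.env, ["s2s", "receiver"])` and exit if the result is not empty.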

## Port Keys

| Key | Required | Description |
|-----|----------|-------------|
| `RIVET_PORT` | Optional | HTTP receiver port for a single-module app (the default is often 8080) |
| `RIVET_CHATBOT_PORT` | Multi-module | Chatbot module port |
| `RIVET_TEAMCHAT_PORT` | Multi-module | Team Chat module port |
| `RIVET_USERS_PORT` | Multi-module | Users module port |
| `RIVET_MEETINGS_PORT` | Multi-module | Meetings module port |
| `RIVET_PHONE_PORT` | Multi-module | Phone module port |
| `RIVET_ACCOUNTS_PORT` | Multi-module | Accounts module port |
| `RIVET_VIDEOSDK_PORT` | Multi-module | Video SDK module port |
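
Environment values arrive as strings, so ports need parsing before use. The sketch below assumes each module runs its own receiver on the same host and therefore needs a distinct port. `Env`, `readPort`, and `readModulePorts` are hypothetical helpers, not Rivet functions.

```typescript
type Env = Record<string, string | undefined>;

// Hypothetical helper: parses one port key, using `fallback` when it is unset or blank.
function readPort(env: Env, key: string, fallback?: number): number {
  const raw = env[key];
  if (raw === undefined || raw.trim() === "") {
    if (fallback !== undefined) return fallback;
    throw new Error(`${key} is not set`);
  }
  const port = Number(raw);
  if (!Number.isInteger(port) || port < 1 || port > 65535) {
    throw new Error(`${key} is not a valid port: ${raw}`);
  }
  return port;
}

// Hypothetical helper: reads several module ports and rejects duplicates.
// Assumption: all receivers bind on the same host, so ports must be unique.
function readModulePorts(env: Env, keys: string[]): Record<string, number> {
  const ports: Record<string, number> = {};
  const owners: Record<number, string> = {};
  for (const key of keys) {
    const port = readPort(env, key);
    if (owners[port] !== undefined) {
      throw new Error(`${key} reuses port ${port} from ${owners[port]}`);
    }
    owners[port] = key;
    ports[key] = port;
  }
  return ports;
}
```

A single-module app might call `readPort(process.env, "RIVET_PORT", 8080)`, while a multi-module app might call `readModulePorts(process.env, ["RIVET_CHATBOT_PORT", "RIVET_TEAMCHAT_PORT"])`.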

## Video SDK-Specific Note

The constructor for Rivet's `videosdk` module takes `clientId` and `clientSecret` fields, but these map to the Video SDK credentials for the app type you configure. Validate this mapping against the current Video SDK credential model before release.
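
One way to make that mapping easy to review is to keep it in a single function. This sketch assumes `RIVET_CLIENT_ID` and `RIVET_CLIENT_SECRET` hold the Video SDK credentials for this deployment. `VideoSdkCredentials` and `videoSdkCredentials` are hypothetical names, and any other constructor options are omitted.

```typescript
type Env = Record<string, string | undefined>;

// Hypothetical shape covering only the two credential fields.
interface VideoSdkCredentials {
  clientId: string;
  clientSecret: string;
}

// Hypothetical helper: maps env keys onto the constructor field names.
// Assumption: these keys contain Video SDK credentials for the configured app type.
function videoSdkCredentials(env: Env): VideoSdkCredentials {
  const clientId = env["RIVET_CLIENT_ID"];
  const clientSecret = env["RIVET_CLIENT_SECRET"];
  if (!clientId || !clientSecret) {
    throw new Error("Video SDK credentials are not configured");
  }
  return { clientId, clientSecret };
}
```

If the credential model changes, only this function needs updating.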

## Example `.env`

```env
RIVET_CLIENT_ID="..."
RIVET_CLIENT_SECRET="..."
RIVET_WEBHOOK_SECRET_TOKEN="..."
RIVET_ACCOUNT_ID="..."
RIVET_REDIRECT_URI="http://YOUR_DEV_HOST:4002"
RIVET_STATE_STORE_SECRET="replace-me"
RIVET_CHATBOT_PORT=4001
RIVET_TEAMCHAT_PORT=4002
```
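
The example contains placeholder values (`...`, `replace-me`, `YOUR_DEV_HOST`) that must be replaced before the app runs. A minimal sketch for catching leftovers follows. It assumes the file has already been loaded into an environment object, and `unreplacedPlaceholders` is a hypothetical helper.

```typescript
type Env = Record<string, string | undefined>;

// Hypothetical helper: lists RIVET_* keys that still hold an example placeholder.
function unreplacedPlaceholders(env: Env): string[] {
  return Object.keys(env).filter((key) => {
    // Ignore variables that do not belong to the Rivet configuration.
    if (!key.startsWith("RIVET_")) return false;
    const value = env[key] ?? "";
    // Whole-value placeholders, or the host placeholder inside a URL.
    return value === "..." || value === "replace-me" || value.includes("YOUR_DEV_HOST");
  });
}
```

The function returns key names only, so its result can be logged without exposing secret values.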
