# Rivet Reference Map

## Canonical Documentation

- Product docs: https://developers.zoom.us/docs/rivet/
- JavaScript docs: https://developers.zoom.us/docs/rivet/javascript/
- TypeDoc reference: https://zoom.github.io/rivet-javascript/modules.html

## Modules (TypeDoc)

From the `@zoom/rivet` TypeDoc module index:
- Accounts
- Chatbot
- Meetings
- Phone
- Team Chat
- Users
- Video SDK

Each module generally exposes:
- One or more `*Client` classes
- An `*Endpoints` wrapper class
- An `*EventProcessor`
- `HttpReceiver` and `AwsLambdaReceiver`
- Shared option, type, and error definitions
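
These naming patterns can be used to sort a module's export names into groups, which may help when comparing a module against its TypeDoc page. This is a minimal sketch, assuming the suffixes hold as listed. The `classifyExports` helper, its group names, and the `Example*` names are hypothetical and not part of `@zoom/rivet`.

```javascript
// Hypothetical helper (not part of @zoom/rivet): group export names by
// the naming patterns each module generally follows.
function classifyExports(names) {
  const groups = {
    clients: [],
    endpoints: [],
    eventProcessors: [],
    receivers: [],
    shared: [],
  };

  for (const name of names) {
    if (name.endsWith("Client")) {
      groups.clients.push(name);
    } else if (name.endsWith("Endpoints")) {
      groups.endpoints.push(name);
    } else if (name.endsWith("EventProcessor")) {
      groups.eventProcessors.push(name);
    } else if (name === "HttpReceiver" || name === "AwsLambdaReceiver") {
      groups.receivers.push(name);
    } else {
      // Assumption: anything unmatched counts as a shared definition.
      groups.shared.push(name);
    }
  }

  return groups;
}

// The Example* names are placeholders, not real Rivet exports.
const groups = classifyExports([
  "ExampleClient",
  "ExampleEndpoints",
  "ExampleEventProcessor",
  "HttpReceiver",
  "AwsLambdaReceiver",
  "ExampleError",
]);

console.log(groups);
```

To check a real module, pass `Object.keys(...)` of the imported module object. Type-only exports are erased at compile time, so they can appear in TypeDoc without appearing in that list.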

## Key API Shapes

- Event subscription:
  - `client.webEventConsumer.event(eventName, handler)`
- Event shortcut examples:
  - `onSlashCommand`, `onButtonClick`, `onChannelMessagePosted`
- Endpoint wrappers:
  - `client.endpoints.<group>.<operation>({ path, query, body })`
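
The subscription and endpoint shapes can be combined so that an event handler calls an endpoint wrapper. This is a minimal sketch that runs against an in-memory stand-in rather than a real Rivet client. `createFakeClient`, `emit`, `calls`, `registerHandlers`, the `example.event` name, `exampleGroup.exampleOperation`, the request fields, and the `{ payload }` handler argument are all assumptions made for illustration; check TypeDoc for the real names and types.

```javascript
// Hypothetical in-memory stand-in for a Rivet client (not part of @zoom/rivet).
// It mirrors only the two call shapes: event subscription and endpoint wrappers.
function createFakeClient() {
  const handlers = new Map();
  const calls = [];

  return {
    calls, // Records each endpoint request for inspection.
    webEventConsumer: {
      // Simplification: keeps one handler per event name.
      event(eventName, handler) {
        handlers.set(eventName, handler);
      },
    },
    endpoints: {
      // Placeholder for <group>.<operation>.
      exampleGroup: {
        async exampleOperation(request) {
          calls.push(request);
        },
      },
    },
    // Hypothetical trigger that simulates an incoming event.
    async emit(eventName, event) {
      const handler = handlers.get(eventName);
      if (handler) await handler(event);
    },
  };
}

// Subscribe to an event and call an endpoint wrapper from the handler.
function registerHandlers(client) {
  // Assumption: the event name and the { payload } argument are illustrative.
  client.webEventConsumer.event("example.event", async ({ payload }) => {
    await client.endpoints.exampleGroup.exampleOperation({
      path: { itemId: payload.id }, // Hypothetical path parameter.
      query: { limit: 10 }, // Hypothetical query parameter.
      body: { note: "received" }, // Hypothetical request body.
    });
  });
}

const client = createFakeClient();
registerHandlers(client);

client
  .emit("example.event", { payload: { id: "abc123" } })
  .then(() => console.log(client.calls))
  .catch(console.error);
```

Passing the client into `registerHandlers` keeps the wiring testable without credentials or a running receiver. The shortcut methods are left out of the sketch because their signatures are not listed here.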

## Important Links for Validation

- Rivet sample app: https://github.com/zoom/rivet-javascript-sample
- ISV starter sample: https://github.com/zoom/isv-rivet-starter
- Rivet server sample: https://github.com/zoom/Rivet-Server-Sample
- Rivet package source: https://github.com/zoom/rivet-javascript
