# Rivet Sample Validation and Observed Drift

Validated sources:
- `zoom/rivet-javascript-sample`
- `zoom/isv-rivet-starter`
- `zoom/Rivet-Server-Sample`
- `zoom/rivet-javascript`

## Lifecycle Patterns Confirmed

- Module clients are instantiated with both auth and receiver options.
- Handlers are registered before, or close to, the `client.start()` call.
- `client.start()` bootstraps the receiver and its server.
- Multi-module samples assign a unique port to each module.
- Webhook callback URLs must end with the `/zoom/events` suffix.
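
The lifecycle order above can be illustrated with a minimal sketch. `SketchClient`, its `on` and `receive` methods, the option names, the event name, and the port numbers are hypothetical stand-ins rather than the Rivet API; only `start()` and the `/zoom/events` suffix come from these notes, and no real server is opened.

```javascript
const EVENTS_PATH = "/zoom/events";

// Hypothetical stand-in for a module client (not the Rivet API).
class SketchClient {
  constructor({ auth, receiver }) {
    this.auth = auth;
    this.port = receiver.port;
    this.handlers = new Map();
    this.started = false;
  }

  // Register one handler per event name.
  on(eventName, handler) {
    this.handlers.set(eventName, handler);
  }

  // Marks the client as listening; a real client would bind its port here.
  start() {
    this.started = true;
  }

  // Simulates an incoming webhook request and reports what happened to it.
  receive(path, event) {
    if (!this.started) return "not-started";
    if (path !== EVENTS_PATH) return "not-found";
    const handler = this.handlers.get(event.name);
    if (!handler) return "unhandled";
    handler(event.payload);
    return "handled";
  }
}

// 1. Instantiate with auth and receiver options (placeholder values, one port per module).
const auth = { clientId: "example-id", clientSecret: "example-secret" };
const moduleA = new SketchClient({ auth, receiver: { port: 4001 } });
const moduleB = new SketchClient({ auth, receiver: { port: 4002 } });

// 2. Register handlers first, so early events are not dropped.
const received = [];
moduleA.on("example.event", (payload) => received.push(payload));

// 3. Start each module.
moduleA.start();
moduleB.start();

const withSuffix = moduleA.receive("/zoom/events", { name: "example.event", payload: 1 });
const withoutSuffix = moduleA.receive("/", { name: "example.event", payload: 2 });
console.log(withSuffix, withoutSuffix); // handled not-found
```

In this sketch, a callback URL without the suffix never reaches the handler, and an event that arrives before `on` is called goes unhandled.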

## Architecture Patterns Confirmed

- Rivet acts as an orchestration layer:
  - Typed endpoint wrappers for API operations.
  - Webhook consumer methods for events.
  - OAuth helper behavior embedded in the client lifecycle.
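
One rough way to picture these three roles behind a single client object is sketched here. `createClient`, `fetchToken`, `transport`, `getItem`, the `/items` path, and the `events` methods are all hypothetical, and acquiring the token inside `start()` is an assumption made for illustration, not a description of Rivet internals.

```javascript
// Hypothetical orchestration layer (not the Rivet API).
function createClient({ fetchToken, transport }) {
  let token = null;
  const handlers = new Map();

  // Auth helper: every endpoint call goes through here to get the token attached.
  function authorizedRequest(method, path) {
    if (token === null) throw new Error("client not started");
    return transport({ method, path, token });
  }

  return {
    // Lifecycle: this sketch assumes the token is obtained at startup.
    start() {
      token = fetchToken();
    },
    // Endpoint wrappers: callers pass arguments instead of building requests.
    endpoints: {
      /** @param {string} id */
      getItem: (id) => authorizedRequest("GET", `/items/${encodeURIComponent(id)}`),
    },
    // Webhook consumer: register a handler, then dispatch events to it by name.
    events: {
      on: (name, handler) => handlers.set(name, handler),
      dispatch: (name, payload) => handlers.get(name)?.(payload),
    },
  };
}

// Fake dependencies so the sketch runs without network access.
const client = createClient({
  fetchToken: () => "example-token",
  transport: (request) => request, // echoes the request back
});

client.events.on("item.created", ({ id }) => client.endpoints.getItem(id));
client.start();

const request = client.events.dispatch("item.created", { id: "a b" });
console.log(request.path); // /items/a%20b
```

The benefit of this shape is that the event handler calls an endpoint wrapper without ever touching the token.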

## Useful Additions Incorporated into Skill

- Multi-module port segregation and webhook endpoint mapping.
- Distinct auth patterns by module.
- Sample-derived operational gotchas for ngrok and OAuth install.
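
A minimal sketch of port segregation and webhook endpoint mapping, assuming each module's local port is exposed through its own public URL (for example, one tunnel per port). `buildWebhookMap`, the module names, ports, and hostnames are hypothetical.

```javascript
// Hypothetical helper: maps each module to its port and webhook callback URL.
function buildWebhookMap(modules) {
  const ownerByPort = new Map();
  const result = {};

  for (const { name, port, publicUrl } of modules) {
    // Fail fast when two modules would bind the same port.
    if (ownerByPort.has(port)) {
      throw new Error(`Port ${port} is used by both ${ownerByPort.get(port)} and ${name}`);
    }
    ownerByPort.set(port, name);

    // An absolute path replaces any path already present on publicUrl.
    result[name] = { port, webhookUrl: new URL("/zoom/events", publicUrl).href };
  }

  return result;
}

// Placeholder modules, ports, and hostnames.
const webhookMap = buildWebhookMap([
  { name: "moduleA", port: 4001, publicUrl: "https://a.example.com" },
  { name: "moduleB", port: 4002, publicUrl: "https://b.example.com/" },
]);

console.log(webhookMap.moduleA.webhookUrl); // https://a.example.com/zoom/events
```

Logging this map at startup gives one place to compare against the callback URLs configured for the app.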

## Contradictions and Drift Notes

- Some docs and samples link to older Team Chat doc paths (`team-chat-apps`); the current docs may have moved to different paths.
- Environment variable names are inconsistent across the sample repos (`StS_*`, `WEBHOOK_SECRET_TOKEN`, per-module keys). This skill standardizes the names in `environment-variables.md`.
- Some sample README commands imply a single port, while module receivers may actually listen on `base+1` or on per-module ports.
- User OAuth behavior depends on the chosen receiver; handle `AwsLambdaReceiver` limitations explicitly.
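
The naming and port drift can be absorbed in one small config step, sketched here under assumptions. Apart from `WEBHOOK_SECRET_TOKEN` and the `base+1` offset, every key and helper name is hypothetical; take the actual standardized names from `environment-variables.md`.

```javascript
// Hypothetical alias table: config key -> accepted variable names, in priority order.
const ALIASES = {
  webhookSecret: ["EXAMPLE_MODULE_WEBHOOK_SECRET", "WEBHOOK_SECRET_TOKEN"],
  clientId: ["EXAMPLE_CLIENT_ID", "EXAMPLE_LEGACY_CLIENT_ID"],
};

// Picks the first non-empty alias for each key and reports every missing key.
function normalizeEnv(env, aliases) {
  const config = {};
  const missing = [];
  for (const [key, names] of Object.entries(aliases)) {
    const found = names.find((name) => env[name]);
    if (found) config[key] = env[found];
    else missing.push(key);
  }
  if (missing.length > 0) throw new Error(`Missing settings: ${missing.join(", ")}`);
  return config;
}

// An explicit per-module port wins; otherwise apply an offset such as base+1.
function resolvePort({ basePort, offset = 0, modulePort }) {
  return modulePort ?? basePort + offset;
}

// Placeholder values; a real app would pass process.env.
const config = normalizeEnv(
  { WEBHOOK_SECRET_TOKEN: "secret", EXAMPLE_LEGACY_CLIENT_ID: "id" },
  ALIASES,
);
const port = resolvePort({ basePort: 4000, offset: 1 });
console.log(config.clientId, port); // id 4001
```

Point the tunnel at the resolved port rather than the one a README command implies.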

## Recommendations

- Keep a local compatibility table that records tested combinations of `rivet_version`, `modules_used`, `auth_flows`, and `receiver_type`.
- Treat the sample repos as patterns, not as a strict source of truth.
- Re-check the TypeDoc reference and the changelog before each release.
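
One possible shape for the compatibility table, with a lookup that could run as a pre-release check. The column names and `AwsLambdaReceiver` come from these notes; `isTested` and all row values are hypothetical placeholders, not real compatibility results.

```javascript
// Placeholder row: replace with combinations you have actually tested.
const COMPATIBILITY = [
  {
    rivet_version: "0.0.0-example",
    modules_used: ["moduleA", "moduleB"],
    auth_flows: ["example-flow"],
    receiver_type: "ExampleReceiver",
  },
];

// Order-insensitive comparison of two string lists.
const sameItems = (a, b) =>
  JSON.stringify([...a].sort()) === JSON.stringify([...b].sort());

// Hypothetical helper: true only when all four columns match a recorded row.
function isTested(table, candidate) {
  return table.some(
    (row) =>
      row.rivet_version === candidate.rivet_version &&
      row.receiver_type === candidate.receiver_type &&
      sameItems(row.modules_used, candidate.modules_used) &&
      sameItems(row.auth_flows, candidate.auth_flows),
  );
}

const current = {
  rivet_version: "0.0.0-example",
  modules_used: ["moduleB", "moduleA"],
  auth_flows: ["example-flow"],
  receiver_type: "ExampleReceiver",
};

console.log(isTested(COMPATIBILITY, current)); // true
console.log(isTested(COMPATIBILITY, { ...current, receiver_type: "AwsLambdaReceiver" })); // false
```

Exact matching is deliberate here: changing any single column, such as the receiver, marks the combination as untested until a new row is added.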
