# Rivet Source Map

## Crawled Docs (local raw-docs)

- `tools/zoom-crawler/raw-docs/developers.zoom.us/docs/rivet/javascript.md`
- `tools/zoom-crawler/raw-docs/developers.zoom.us/docs/rivet/javascript/get-started.md`
- `tools/zoom-crawler/raw-docs/developers.zoom.us/docs/rivet/javascript/authorization.md`
- `tools/zoom-crawler/raw-docs/developers.zoom.us/docs/rivet/javascript/apis-events.md`
- `tools/zoom-crawler/raw-docs/developers.zoom.us/docs/rivet/javascript/config-options.md`
- `tools/zoom-crawler/raw-docs/developers.zoom.us/docs/rivet/javascript/deployment.md`
- `tools/zoom-crawler/raw-docs/developers.zoom.us/docs/rivet/javascript/event-shortcuts.md`
- `tools/zoom-crawler/raw-docs/zoom.github.io/rivet-javascript/` (TypeDoc crawl)

## External Validation Repos (GitHub `owner/repo`)

- `zoom/rivet-javascript-sample`
- `zoom/isv-rivet-starter`
- `zoom/Rivet-Server-Sample`
- `zoom/rivet-javascript`
