# Rivet Versioning and Compatibility

## Upgrade Strategy

Start from the standard SDK upgrade workflow:
- [../../general/references/sdk-upgrade-workflow.md](../../general/references/sdk-upgrade-workflow.md)

For Rivet, treat each upgrade as three parallel checks:
1. Changes in the `@zoom/rivet` package release
2. Changes in the underlying Zoom APIs and event payloads
3. Changes in the Marketplace app configuration and scopes
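
One way to keep these three checks side by side is to record a small snapshot of the current and target state and diff them. This is a minimal sketch, assuming you maintain the snapshots by hand; the snapshot format, `diffLists`, `compareSnapshots`, and all version, event, and scope values are hypothetical and not part of Rivet.

```javascript
// Returns the sorted entries added to and removed from a list.
function diffLists(before, after) {
  const beforeSet = new Set(before);
  const afterSet = new Set(after);
  return {
    added: [...afterSet].filter((item) => !beforeSet.has(item)).sort(),
    removed: [...beforeSet].filter((item) => !afterSet.has(item)).sort(),
  };
}

// Hypothetical helper: one result per upgrade check.
function compareSnapshots(current, target) {
  return {
    packageChanged: current.rivetVersion !== target.rivetVersion,
    events: diffLists(current.events, target.events),
    scopes: diffLists(current.scopes, target.scopes),
  };
}

// Assumption: placeholder values, not real releases, events, or scopes.
const currentSnapshot = {
  rivetVersion: "1.0.0",
  events: ["example.created", "example.deleted"],
  scopes: ["example:read"],
};
const targetSnapshot = {
  rivetVersion: "1.1.0",
  events: ["example.created", "example.updated"],
  scopes: ["example:read", "example:write"],
};

const report = compareSnapshots(currentSnapshot, targetSnapshot);
console.log(JSON.stringify(report, null, 2));
```

Reporting each check separately makes it easier to spot a scope or event change even when the package version stays the same.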

## Compatibility Risks

- Module and authentication behavior that drifts between versions.
- Changes to type aliases or endpoint wrapper signatures.
- Differences in event payload shape for a given webhook event type.
- Receiver behavior changes in Node.js or Lambda runtime environments.
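
Payload shape differences can be caught by comparing a webhook body captured before the upgrade with one captured after it. The following is a sketch under the assumption that you keep such fixtures; `describeShape`, `diffShapes`, and the sample payloads are hypothetical and do not reflect a real Zoom event schema.

```javascript
// Maps every path in a JSON value to its type. Arrays are sampled by their first element only.
function describeShape(value, path = "$", shape = new Map()) {
  if (Array.isArray(value)) {
    shape.set(path, "array");
    if (value.length > 0) describeShape(value[0], `${path}[]`, shape);
  } else if (value !== null && typeof value === "object") {
    shape.set(path, "object");
    for (const [key, child] of Object.entries(value)) {
      describeShape(child, `${path}.${key}`, shape);
    }
  } else {
    shape.set(path, value === null ? "null" : typeof value);
  }
  return shape;
}

// Lists paths that were removed, changed type, or were added.
function diffShapes(before, after) {
  const oldShape = describeShape(before);
  const newShape = describeShape(after);
  const changes = [];
  for (const [path, type] of oldShape) {
    if (!newShape.has(path)) {
      changes.push(`removed ${path}`);
    } else if (newShape.get(path) !== type) {
      changes.push(`retyped ${path}: ${type} -> ${newShape.get(path)}`);
    }
  }
  for (const path of newShape.keys()) {
    if (!oldShape.has(path)) changes.push(`added ${path}`);
  }
  return changes;
}

// Assumption: placeholder fixtures, not real Zoom payloads.
const beforeUpgrade = { event: "example.event", payload: { object: { id: 123, topic: "Demo" } } };
const afterUpgrade = { event: "example.event", payload: { object: { id: "123", host: "a" } } };

const shapeChanges = diffShapes(beforeUpgrade, afterUpgrade);
console.log(shapeChanges.join("\n"));
```

Optional fields may be absent from any single capture, so treat a `removed` entry as a prompt to check the documentation rather than proof of a breaking change.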

## Version Signals

- The `@zoom/rivet` version declared in `package.json`.
- TypeDoc pages for modules, classes, and type aliases at `zoom.github.io/rivet-javascript`.
- Changelog updates at https://developers.zoom.us/changelog/.
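
The entry in `package.json` may be a range, so it can differ from the version that actually gets installed. A minimal sketch for reading both signals, assuming npm with a `package-lock.json` that has a `packages` map (lockfile version 2 or 3); `readRivetVersion` and the version numbers are hypothetical.

```javascript
const PACKAGE_NAME = "@zoom/rivet";

// Matches an exact version such as 1.2.3 or 1.2.3-beta.1, but not a range such as ^1.2.3.
const EXACT_VERSION = /^\d+\.\d+\.\d+(?:-[0-9A-Za-z.-]+)?(?:\+[0-9A-Za-z.-]+)?$/;

// Hypothetical helper: takes the parsed contents of package.json and package-lock.json.
function readRivetVersion(pkg, lock) {
  const declared =
    pkg.dependencies?.[PACKAGE_NAME] ?? pkg.devDependencies?.[PACKAGE_NAME] ?? null;
  const locked = lock.packages?.[`node_modules/${PACKAGE_NAME}`]?.version ?? null;
  return { declared, locked, pinned: declared !== null && EXACT_VERSION.test(declared) };
}

// Assumption: placeholder versions, not real releases.
const versionInfo = readRivetVersion(
  { dependencies: { "@zoom/rivet": "^1.0.0" } },
  { packages: { "node_modules/@zoom/rivet": { version: "1.2.0" } } },
);
console.log(versionInfo);
```

From the command line, `npm ls @zoom/rivet` reports the installed version.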

## Safe Upgrade Checklist

- Pin the current and target `@zoom/rivet` versions.
- Compare the TypeDoc module pages for changed constructor options and endpoints.
- Validate the event names and payload fields your handlers use.
- Revalidate the OAuth install and callback flow, including token persistence.
- Revalidate each module's port and its `/zoom/events` endpoint mapping.
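
The port and `/zoom/events` check can be partly automated. This is a sketch assuming each module listens on its own port and serves webhooks at `/zoom/events`; the module names, port numbers, host, and both helper functions are hypothetical.

```javascript
const EVENTS_PATH = "/zoom/events";

// Returns every port that more than one module claims.
function findPortConflicts(modulePorts) {
  const modulesByPort = new Map();
  for (const [name, port] of Object.entries(modulePorts)) {
    modulesByPort.set(port, [...(modulesByPort.get(port) ?? []), name]);
  }
  return [...modulesByPort]
    .filter(([, modules]) => modules.length > 1)
    .map(([port, modules]) => ({ port, modules }));
}

// Builds the local webhook URL expected for each module.
function buildEventUrls(modulePorts, host = "localhost") {
  return Object.fromEntries(
    Object.entries(modulePorts).map(([name, port]) => [
      name,
      `http://${host}:${port}${EVENTS_PATH}`,
    ]),
  );
}

// Assumption: placeholder module names and ports; moduleB and moduleC collide on purpose.
const modulePorts = { moduleA: 4001, moduleB: 4002, moduleC: 4002 };

const conflicts = findPortConflicts(modulePorts);
const eventUrls = buildEventUrls(modulePorts);
console.log(conflicts, eventUrls);
```

The generated URLs can then be compared by hand with whatever proxy or tunnel routes your Marketplace webhook endpoints to each module.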
