# Zoom Rivet SDK (Overview)

Rivet is a server-side framework for building Zoom integrations in JavaScript or TypeScript.

For full documentation and navigation, start at [SKILL.md](SKILL.md).

## Quick Links

- [Architecture and Lifecycle](concepts/architecture-and-lifecycle.md)
- [High-Level Scenarios](scenarios/high-level-scenarios.md)
- [Getting Started Pattern](examples/getting-started-pattern.md)
- [Multi-Client Pattern](examples/multi-client-pattern.md)
- [Reference Map](references/rivet-reference-map.md)
- [Sample Validation](references/samples-validation.md)
- [Common Issues](troubleshooting/common-issues.md)
