# Rivet High-Level Scenarios

## 1) Team Chat Standup Bot with Channel Intelligence

- Modules: `ChatbotClient` + `TeamChatClient`
- Auth: Client Credentials for the chatbot, plus User OAuth or Server-to-Server (S2S) OAuth for the Team Chat APIs
- Flow:
  1. A slash command arrives at the chatbot webhook.
  2. The bot queries channel and member lists through the Team Chat endpoints.
  3. The bot posts or updates interactive message cards.
- Risks:
  - App scopes that do not match the endpoints being called cause those calls to fail.
  - A wrong port in the Marketplace event subscription URL prevents callbacks from reaching the bot.
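
The flow above can be sketched as a single handler. This is a minimal sketch, assuming thin adapters around `TeamChatClient` and `ChatbotClient`; the adapter methods (`listChannels`, `listMembers`, `postCard`, `updateCard`), the `command` fields, and the card shape are hypothetical, not Rivet's API.

```javascript
// Hypothetical adapters: `teamChat` and `chatbot` wrap the real Rivet clients.
// All method names, command fields, and the card shape are assumptions.
async function handleStandupCommand(command, { teamChat, chatbot }) {
  // Post a placeholder card first so the user gets immediate feedback.
  const messageId = await chatbot.postCard(command.replyTo, {
    title: "Standup",
    lines: ["Collecting channel members..."],
  });

  // Look up the requested channel, then its members.
  const channels = await teamChat.listChannels(command.userId);
  const channel = channels.find((c) => c.name === command.channelName);

  let lines;
  if (channel) {
    const members = await teamChat.listMembers(channel.id);
    lines = members.map((m) => `${m.name}: waiting for update`);
  } else {
    lines = [`Channel not found: ${command.channelName}`];
  }

  // Replace the placeholder content on the same message.
  await chatbot.updateCard(messageId, { title: "Standup", lines });
  return lines;
}
```

Passing the two adapters separately mirrors the split auth model, so a scope failure can be traced to the client that raised it.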

## 2) ISV Admin Automation Service

- Modules: `UsersS2SAuthClient`, `MeetingsS2SAuthClient`, optionally `AccountsS2SAuthClient`
- Auth: S2S OAuth
- Flow:
  1. The backend receives an internal request to create or update Zoom resources.
  2. The service calls Rivet endpoint methods, which wrap the underlying REST calls.
  3. Webhooks confirm that the operation completed.
- Risks:
  - A missing `accountId` or stale S2S credentials cause authentication to fail.
  - Event and API schemas can differ across versions.
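
One way to wire these steps together is to validate S2S settings at startup and track each request until its webhook arrives. This is a minimal sketch: the environment variable names, the `api.createMeeting` adapter, and `OperationTracker` are hypothetical, and the `meeting.created` event name and payload path are assumptions to check against the installed version.

```javascript
// Fail at startup if a setting is missing. Variable names are hypothetical.
function requireS2SConfig(env) {
  const required = ["ZOOM_CLIENT_ID", "ZOOM_CLIENT_SECRET", "ZOOM_ACCOUNT_ID"];
  const missing = required.filter((name) => !env[name]);
  if (missing.length > 0) {
    throw new Error(`Missing S2S settings: ${missing.join(", ")}`);
  }
  return {
    clientId: env.ZOOM_CLIENT_ID,
    clientSecret: env.ZOOM_CLIENT_SECRET,
    accountId: env.ZOOM_ACCOUNT_ID,
  };
}

// Hypothetical tracker; `api` wraps the real MeetingsS2SAuthClient calls.
class OperationTracker {
  constructor(api) {
    this.api = api;
    this.states = new Map();
  }

  async createMeeting(request) {
    const meeting = await this.api.createMeeting(request);
    const id = String(meeting.id);
    // The webhook may already have arrived, so never overwrite an existing state.
    if (!this.states.has(id)) this.states.set(id, "pending");
    return id;
  }

  onWebhook(event) {
    // Assumed event name and payload path.
    const id = event.payload?.object?.id;
    if (event.event !== "meeting.created" || id === undefined) return false;
    this.states.set(String(id), "confirmed");
    return true;
  }
}
```

Normalizing IDs to strings keeps the API response and the webhook matched even if one side sends a number and the other a string.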

## 3) Video SDK API Operations and Recording Workflow

- Module: `VideoSdkClient`
- Auth: Video SDK JWT
- Flow:
  1. Create, list, and manage sessions.
  2. Call the recording, bring-your-own-storage (BYOS), and report endpoints.
  3. React to session and recording webhooks.
- Risks:
  - Using the wrong credential type (OAuth client credentials instead of the Video SDK key and secret).
  - Missing field changes in the recording and BYOS endpoints after an upgrade.
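
Both risks can be made to fail loudly with small guards around the webhook step. This is a minimal sketch: the helper names and environment variables are hypothetical, and the payload path and field names (`recording_files`, `download_url`) are assumptions to verify against the current event schema.

```javascript
// Hypothetical variable names, kept distinct from any OAuth client settings.
function loadVideoSdkCredentials(env) {
  const key = env.VIDEO_SDK_KEY;
  const secret = env.VIDEO_SDK_SECRET;
  if (!key || !secret) {
    throw new Error("Video SDK key and secret are required");
  }
  return { key, secret };
}

// Dispatch a webhook to the handler registered for its event name.
function createSessionRouter(handlers) {
  return async function route(event) {
    const handler = handlers.get(event.event);
    if (!handler) return "ignored";
    await handler(event.payload.object); // assumed payload path
    return "handled";
  };
}

// Throw on an unexpected shape instead of silently skipping recordings.
// The field names here are assumptions.
function readRecordingUrls(object) {
  if (!Array.isArray(object.recording_files)) {
    throw new Error("Unexpected schema: recording_files is not an array");
  }
  return object.recording_files.map((file) => {
    if (typeof file.download_url !== "string") {
      throw new Error("Unexpected schema: download_url is missing");
    }
    return file.download_url;
  });
}
```

A recording handler registered in the `handlers` map can call `readRecordingUrls` first, so a renamed field surfaces as an error right after an upgrade.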

## 4) AWS Lambda Event Receiver Deployment

- Module: product-specific client + `AwsLambdaReceiver`
- Flow:
  1. Instantiate the client with `receiver: new AwsLambdaReceiver(...)`.
  2. Export a Lambda handler that delegates to the handler returned by `await client.start()`.
  3. Front the function with API Gateway, and use serverless-offline to mirror it locally.
- Risks:
  - Expecting User OAuth to work with a receiver that does not support that flow.
  - A secret token that differs across Lambda environments.
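
The delegation step can be sketched as a small factory. This is a minimal sketch, assuming a hypothetical `createClient(secretToken)` that builds the product client with its `AwsLambdaReceiver`. The environment variable name, the `(event, context, callback)` signature of the returned handler, and reusing one `start()` result across warm invocations are all assumptions.

```javascript
// `createClient` is hypothetical: it returns a client whose start() resolves
// to the receiver's Lambda handler. The variable name is also an assumption.
function createLambdaHandler(createClient, env) {
  const secretToken = env.ZOOM_WEBHOOK_SECRET_TOKEN;
  if (!secretToken) {
    throw new Error("ZOOM_WEBHOOK_SECRET_TOKEN is not set");
  }

  let started; // cached promise, reused while the container stays warm

  return async function handler(event, context, callback) {
    if (!started) {
      started = createClient(secretToken)
        .start()
        .catch((err) => {
          started = undefined; // let the next invocation retry startup
          throw err;
        });
    }
    const delegate = await started;
    return delegate(event, context, callback);
  };
}
```

The entry module would then export it with `exports.handler = createLambdaHandler(createClient, process.env);`, and an environment with no secret token fails at load time rather than on the first webhook.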

## 5) Multi-Tenant Event Router

- Modules: one or more clients, backed by external token and state stores
- Flow:
  1. Receive the webhook.
  2. Resolve the tenant and its token context.
  3. Execute the routed API action.
  4. Persist audit and retry state.
- Risks:
  - Relying only on an in-memory token store (tokens are lost on restart).
  - Missing idempotency, so retried webhook events are processed more than once.
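
The four steps can be sketched as one routing function with an idempotency check. This is a minimal sketch: the store interfaces (`dedupe`, `tokens`, `audit`), the `actions` map, and the normalized event fields (`id`, `tenantId`, `type`) are hypothetical, and `id` is assumed to stay the same across retries of one event.

```javascript
// All stores are hypothetical and expected to be external (durable).
// dedupe.claim(id) is assumed to be atomic and to return false if already claimed.
async function routeWebhook(event, { dedupe, tokens, audit, actions }) {
  const action = actions.get(event.type);
  if (!action) return "ignored";

  // Skip events that are already processed or in progress.
  if (!(await dedupe.claim(event.id))) return "duplicate";

  try {
    // Resolve the tenant's token, then run the routed action.
    const token = await tokens.get(event.tenantId);
    if (!token) throw new Error(`No token for tenant ${event.tenantId}`);
    await action(event, token);
  } catch (err) {
    // Release the claim so a retried delivery can run again.
    await dedupe.release(event.id);
    await audit.record({ id: event.id, status: "failed", reason: err.message });
    throw err;
  }

  await audit.record({ id: event.id, status: "done" });
  return "done";
}
```

A process that crashes mid-action never releases its claim, so a production store would likely expire in-progress claims after a timeout.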
