# Rivet Common Issues

## Webhooks never reach handlers

Symptoms:
- `client.start()` succeeds, but no event callbacks fire.

Checks:
- The Marketplace endpoint URL points to the correct module's port.
- The endpoint URL ends with the `/zoom/events` suffix.
- `webhooksSecretToken` matches the value in the app configuration.
- The ngrok tunnel is active and forwards to the receiver port.
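
The routing checks can be scripted before debugging the handlers themselves. This is a minimal sketch, not part of Rivet: `Tunnel`, `checkWebhookRoute`, and the example URLs and ports are hypothetical, and it assumes you copy the tunnel's public URL and local address from the ngrok output. It does not verify `webhooksSecretToken`.

```typescript
// Hypothetical shape: the tunnel's public URL and the local address it forwards to.
interface Tunnel {
  publicUrl: string;
  localAddr: string;
}

// Hypothetical helper: returns one message per routing problem (empty if none).
function checkWebhookRoute(
  endpointUrl: string,
  tunnel: Tunnel,
  receiverPort: number,
): string[] {
  const problems: string[] = [];
  const endpoint = new URL(endpointUrl);

  if (!endpoint.pathname.endsWith("/zoom/events")) {
    problems.push("endpoint is missing the /zoom/events suffix");
  }
  if (endpoint.origin !== new URL(tunnel.publicUrl).origin) {
    problems.push("endpoint does not use the active tunnel URL");
  }

  // URL.port is empty for default ports, so fall back to 443 or 80.
  const local = new URL(tunnel.localAddr);
  const localPort = Number(local.port || (local.protocol === "https:" ? 443 : 80));
  if (localPort !== receiverPort) {
    problems.push(`tunnel forwards to ${localPort}, receiver listens on ${receiverPort}`);
  }
  return problems;
}

// Placeholder values: correct host, but no suffix and the wrong local port.
const routeProblems = checkWebhookRoute(
  "https://tunnel.example.com/",
  { publicUrl: "https://tunnel.example.com", localAddr: "http://localhost:3000" },
  8080,
);
console.log(routeProblems.join("\n"));
// endpoint is missing the /zoom/events suffix
// tunnel forwards to 3000, receiver listens on 8080
```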

## OAuth install/callback fails

Symptoms:
- The redirect from the install page fails, or the OAuth callback returns an error.

Checks:
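- `installerOptions.redirectUri` exactly matches the OAuth redirect URL registered in Marketplace.
- The `stateStore` value is set and does not change between the install request and the callback.
- The receiver mode supports User OAuth (confirm this in particular when using the Lambda receiver).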
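
An exact-match failure is often a small difference, such as a trailing slash, that is hard to spot by eye. The sketch below names the URL component that differs and reads the `stateStore` value from the `RIVET_STATE_STORE_SECRET` environment key so it stays the same across restarts. The helper names and the URLs are hypothetical.

```typescript
// Hypothetical helper: lists the URL parts that differ (empty on an exact match).
function diffRedirectUri(configured: string, registered: string): string[] {
  if (configured === registered) return [];

  const a = new URL(configured);
  const b = new URL(registered);
  const parts = ["protocol", "host", "pathname", "search", "hash"] as const;
  const diffs: string[] = parts.filter((part) => a[part] !== b[part]);

  // The strings differ but parse identically, e.g. host letter case.
  return diffs.length > 0 ? diffs : ["formatting"];
}

// Hypothetical helper: reads the state store signing secret.
function requireStateStore(env: Record<string, string | undefined>): string {
  const value = env["RIVET_STATE_STORE_SECRET"];
  if (!value) throw new Error("RIVET_STATE_STORE_SECRET is not set");
  return value;
}

// Placeholder URLs that differ only by a trailing slash.
const redirectDiff = diffRedirectUri(
  "https://app.example.com/callback/",
  "https://app.example.com/callback",
);
console.log(redirectDiff.join(", ")); // pathname
```

Failing when the key is missing avoids falling back to a value generated at startup, which would change if the process restarts between install and callback.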

## Multi-module runtime conflicts

Symptoms:
- One module works while another fails silently.

Checks:
- Every module uses a unique port.
- Event subscriptions target the correct module endpoint.
- Environment variables for one module are not accidentally passed to another module.
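
One way to catch port and environment mix-ups at startup is sketched below. It assumes a convention of one variable prefix per module; that convention, the helper names, the module names, and the ports are hypothetical rather than anything Rivet requires.

```typescript
// Hypothetical per-module settings.
interface ModuleConfig {
  name: string;
  port: number;
}

// Returns "port: moduleA, moduleB" for every port claimed by more than one module.
function findPortConflicts(modules: ModuleConfig[]): string[] {
  const byPort = new Map<number, string[]>();
  for (const mod of modules) {
    byPort.set(mod.port, [...(byPort.get(mod.port) ?? []), mod.name]);
  }
  return Array.from(byPort)
    .filter(([, names]) => names.length > 1)
    .map(([port, names]) => `${port}: ${names.join(", ")}`);
}

// Assumed convention: keep only PREFIX_* keys and strip the prefix.
function envForModule(
  env: Record<string, string>,
  prefix: string,
): Record<string, string> {
  const scoped: Record<string, string> = {};
  for (const key of Object.keys(env)) {
    if (key.startsWith(`${prefix}_`)) {
      scoped[key.slice(prefix.length + 1)] = env[key];
    }
  }
  return scoped;
}

// Placeholder modules, two of which share a port.
const conflicts = findPortConflicts([
  { name: "alpha", port: 8080 },
  { name: "beta", port: 8081 },
  { name: "gamma", port: 8080 },
]);
console.log(conflicts.join("\n")); // 8080: alpha, gamma
```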

## API-only mode confusion

Symptoms:
- The OAuth flow does not work when the receiver is disabled.

Checks:
- `disableReceiver: true` also disables the OAuth flow.
- To combine OAuth with API-only usage, keep the receiver enabled and relax webhook verification only as the documentation describes.
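
A small guard can surface this conflict at startup instead of at install time. This sketch assumes that the presence of `installerOptions` means the app expects the OAuth flow; `OptionsSubset` and `assertOAuthHasReceiver` are hypothetical and cover only the two options involved, not the full client configuration.

```typescript
// Hypothetical subset of the client options; only the relevant fields are modeled.
interface OptionsSubset {
  disableReceiver?: boolean;
  installerOptions?: { redirectUri: string };
}

// Assumption: installerOptions being set means the app expects the OAuth flow.
function assertOAuthHasReceiver(options: OptionsSubset): void {
  if (options.disableReceiver === true && options.installerOptions !== undefined) {
    throw new Error("disableReceiver: true conflicts with installerOptions");
  }
}

// API-only without OAuth: passes.
assertOAuthHasReceiver({ disableReceiver: true });

// OAuth with the receiver left enabled: passes. The URL is a placeholder.
assertOAuthHasReceiver({
  installerOptions: { redirectUri: "https://app.example.com/callback" },
});
```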

## Sample parity mismatches

Symptoms:
- A sample fails in your environment even when you follow it exactly.

Checks:
- Rename the sample's environment variable keys to match your project's naming standard.
- Reconcile the sample README's assumptions with the current TypeDoc signatures.
- Verify that each module uses the auth type its app is configured for (Client Credentials, User OAuth, or S2S).
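
Key normalization and the auth type check can be combined into one preflight step. In this sketch the project key names and the required-key lists follow the standardized Rivet `.env` keys; the alias table is hypothetical.

```typescript
type AuthType = "client-credentials" | "user-oauth" | "s2s";

// Hypothetical aliases: sample key name -> project key name.
const aliases: Record<string, string> = {
  CLIENT_ID: "RIVET_CLIENT_ID",
  CLIENT_SECRET: "RIVET_CLIENT_SECRET",
  ACCOUNT_ID: "RIVET_ACCOUNT_ID",
  REDIRECT_URI: "RIVET_REDIRECT_URI",
};

// Required keys per auth type.
const requiredKeys: Record<AuthType, string[]> = {
  "client-credentials": ["RIVET_CLIENT_ID", "RIVET_CLIENT_SECRET"],
  "user-oauth": ["RIVET_CLIENT_ID", "RIVET_CLIENT_SECRET", "RIVET_REDIRECT_URI", "RIVET_STATE_STORE_SECRET"],
  s2s: ["RIVET_CLIENT_ID", "RIVET_CLIENT_SECRET", "RIVET_ACCOUNT_ID"],
};

// Copies aliased values to project keys without overwriting existing project keys.
function normalizeEnv(env: Record<string, string>): Record<string, string> {
  const normalized = { ...env };
  for (const sampleKey of Object.keys(aliases)) {
    const projectKey = aliases[sampleKey];
    if (sampleKey in env && !(projectKey in env)) {
      normalized[projectKey] = env[sampleKey];
    }
  }
  return normalized;
}

// Lists required keys that are absent or empty after normalization.
function missingKeys(authType: AuthType, env: Record<string, string>): string[] {
  const normalized = normalizeEnv(env);
  return requiredKeys[authType].filter((key) => !normalized[key]);
}

// Placeholder values copied from a sample that uses unprefixed names.
const sampleEnv = { CLIENT_ID: "id", CLIENT_SECRET: "secret" };
console.log(missingKeys("s2s", sampleEnv).join(", ")); // RIVET_ACCOUNT_ID
```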
