# RTMS 5-Minute Preflight Runbook

Run these checks before deep debugging. They catch the most frequent RTMS issues quickly.

## Skill Doc Standard Note

- The standard agent-skill entrypoint is `SKILL.md`.
- This runbook is a recommended operational convention, not a required skill file.
- By convention, `SKILL.md` also serves as the navigation point for larger skill docs.

## 1) Confirm Architecture Assumption

- RTMS is backend-first: your backend ingests the media.
- A frontend is optional and should consume backend outputs (WebSocket, SSE, etc.).

If the implementation assumes RTMS runs in the frontend only, redesign it before continuing.
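
A minimal sketch of what "consume backend outputs" can look like, assuming SSE is the chosen transport. The `sse_frame` helper, the `transcript` event name, and the JSON shape are hypothetical.

```bash
# Hypothetical helper: wrap one processed backend output in an SSE frame.
# $1 = event name, $2 = single-line payload (assumed to contain no newlines)
sse_frame() {
  # An SSE frame is a set of "field: value" lines ended by a blank line.
  printf 'event: %s\ndata: %s\n\n' "$1" "$2"
}

# Hypothetical event name and payload shape.
sse_frame transcript '{"text":"hello"}'
```

In this setup the browser only reads frames like this one from your backend and never opens an RTMS connection itself.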

## 2) Confirm Event-Triggered Kickoff

- Processing starts only after one of the RTMS lifecycle start events arrives:
  - `meeting.rtms_started`
  - `webinar.rtms_started`
  - `session.rtms_started`
- Stop events should deactivate the pipeline.

If media handling begins before a start event arrives, session gating is wrong.
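
The gating rule can be sketched as a small state switch. This assumes the stop events are named `*.rtms_stopped` and that stream IDs are safe to use as file names; `handle_event`, `is_active`, and the marker-file store are hypothetical stand-ins for your own session state.

```bash
# Hypothetical state store: one marker file per active stream.
STATE_DIR="$(mktemp -d)"

# $1 = event name, $2 = rtms_stream_id (assumed to be filename-safe)
handle_event() {
  case "$1" in
    meeting.rtms_started|webinar.rtms_started|session.rtms_started)
      touch "$STATE_DIR/$2" ;;   # start event: activate the pipeline
    meeting.rtms_stopped|webinar.rtms_stopped|session.rtms_stopped)
      rm -f "$STATE_DIR/$2" ;;   # assumed stop event names: deactivate it
    *)
      echo "ignored: $1" ;;      # any other event leaves state unchanged
  esac
}

# Succeeds only between a start event and the matching stop event.
is_active() { [ -e "$STATE_DIR/$1" ]; }

handle_event meeting.rtms_started stream-1
is_active stream-1 && echo "stream-1 active"
```

Calling `is_active` at the top of the media handler keeps processing tied to the lifecycle events.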

## 3) Confirm Product-Specific IDs

- Meetings/Webinars: use `meeting_uuid`
- Video SDK: use `session_id`
- All products: use `rtms_stream_id` from the event payload to identify the stream

Using the wrong ID field commonly breaks the handshake or its signature.
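
A rough sketch for checking the ID choice by hand, assuming `openssl` is installed and the handshake signature is a hex HMAC-SHA256 of `client_id,<product ID>,rtms_stream_id` keyed with the client secret. That message layout is an assumption to confirm against the RTMS docs, and both function names and all sample values are hypothetical.

```bash
# Map an event name to the payload field that holds the product-specific ID.
id_field_for_event() {
  case "$1" in
    meeting.*|webinar.*) echo meeting_uuid ;;
    session.*)           echo session_id ;;
    *)                   return 1 ;;   # unknown product
  esac
}

# Assumed layout: HMAC-SHA256 over "client_id,product_id,rtms_stream_id".
# $1 = client ID, $2 = meeting_uuid or session_id, $3 = rtms_stream_id, $4 = client secret
handshake_signature() {
  printf '%s,%s,%s' "$1" "$2" "$3" \
    | openssl dgst -sha256 -hmac "$4" \
    | awk '{print $NF}'   # keep only the hex digest
}

id_field_for_event session.rtms_started
handshake_signature demo-client demo-session demo-stream demo-secret
```

If this value differs from what your service sends, compare the middle field first. Use it for local debugging only, since the secret is visible in the process list while `openssl` runs.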

## 4) Confirm Webhook Handling Pattern

- Respond with HTTP `200` immediately.
- Do heavy work asynchronously, after the response is sent.
- Verify the webhook signature if a secret token is configured.

Slow webhook responses can trigger retries and duplicate stream attempts.
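
A minimal sketch of the verify, acknowledge, then defer order. It assumes `openssl` is installed and that the signature header equals `v0=` plus the hex HMAC-SHA256 of `v0:<timestamp>:<raw body>`; confirm that format against the webhook docs. The function names and sample values are hypothetical, and echoing a status code stands in for sending the HTTP response.

```bash
WORK_LOG="$(mktemp)"

# Assumed format: "v0=" + HMAC-SHA256("v0:<timestamp>:<raw body>").
# $1 = secret token, $2 = timestamp, $3 = raw body
expected_signature() {
  printf 'v0=%s\n' "$(printf 'v0:%s:%s' "$2" "$3" \
    | openssl dgst -sha256 -hmac "$1" | awk '{print $NF}')"
}

# Hypothetical slow work, such as connecting to the stream.
process_event() { sleep 1; printf '%s\n' "$1" >> "$WORK_LOG"; }

# $1 = secret token (may be empty), $2 = timestamp, $3 = raw body, $4 = received signature
handle_webhook() {
  # Verify only when a secret token is configured.
  if [ -n "$1" ] && [ "$4" != "$(expected_signature "$1" "$2" "$3")" ]; then
    echo 401
    return 1
  fi
  echo 200                               # acknowledge first
  process_event "$3" >/dev/null 2>&1 &   # then defer the heavy work
}

body='{"event":"meeting.rtms_started"}'
sig="$(expected_signature demo-token 1700000000 "$body")"
handle_webhook demo-token 1700000000 "$body" "$sig"
wait   # demo only: let the background job finish
```

A production handler would normally hash the raw request bytes (not re-serialized JSON) and compare signatures in constant time.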

## 5) Confirm Connection and Heartbeat

- Keep exactly one active connection per stream/session reference.
- Answer heartbeat pings as the protocol requires.
- Implement an explicit reconnection strategy.

Missing heartbeat handling leads to unexpected disconnects.
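
The three checks above can be sketched as small helpers: a `mkdir` lock for the single-connection rule, a heartbeat reply, and capped exponential backoff for reconnects. The `msg_type` value `13` and the echoed `timestamp` are assumptions to confirm against the RTMS protocol reference; the helper names and the 30-second cap are hypothetical.

```bash
LOCK_DIR="$(mktemp -d)"

# mkdir fails if the directory exists, so only the first caller wins the stream.
# $1 = stream/session reference (assumed to be filename-safe)
claim_stream()   { mkdir "$LOCK_DIR/$1" 2>/dev/null; }
release_stream() { rmdir "$LOCK_DIR/$1"; }

# Assumed reply shape: msg_type 13 echoing the timestamp from the ping.
heartbeat_reply() { printf '{"msg_type":13,"timestamp":%s}\n' "$1"; }

# Seconds to wait before reconnect attempt $1 (0-based): 1, 2, 4, 8, 16, then 30.
backoff_delay() {
  if [ "$1" -ge 5 ]; then echo 30; else echo $((1 << $1)); fi
}

claim_stream stream-1 && echo "connect"
claim_stream stream-1 || echo "duplicate ignored"
```

Release the claim when the stream stops so a later start event for the same reference can connect again.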

## 6) Confirm Media Subscription/Gating

- Ensure the requested media types match your processing path.
- Reject or ignore media packets for inactive sessions.
- Expose a pipeline status endpoint for observability.

These checks keep packets from being processed silently while the session lifecycle is inactive.
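
One way to sketch the gate, assuming active sessions and subscribed media types are kept as space-separated lists. The session IDs, media type names, function names, and the `active_sessions` status field are all hypothetical.

```bash
# Hypothetical in-memory state (values must not contain spaces).
ACTIVE_SESSIONS="sess-a sess-b"
SUBSCRIBED_MEDIA="audio transcript"

# Succeeds if word $2 appears in the space-separated list $1.
contains() {
  case " $1 " in
    *" $2 "*) return 0 ;;
    *)        return 1 ;;
  esac
}

# $1 = session reference, $2 = media type; always reports a decision.
gate_packet() {
  if ! contains "$ACTIVE_SESSIONS" "$1"; then
    echo "rejected: inactive session"
  elif ! contains "$SUBSCRIBED_MEDIA" "$2"; then
    echo "rejected: unsubscribed media type"
  else
    echo "accepted"
  fi
}

# Body a status endpoint might return; unquoted expansion splits the list on purpose.
pipeline_status() {
  set -- $ACTIVE_SESSIONS
  printf '{"active_sessions":%d}\n' "$#"
}

gate_packet sess-a audio
pipeline_status
```

Logging a reason for every rejection makes dropped packets visible instead of silent.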

## 7) Quick Probe Checklist

- `GET /api/health` reports that the service is alive.
- `GET /api/pipeline/status` shows the expected number of active sessions.
- Mock/media probes show:
  - media before start -> rejected
  - start event -> pipeline active
  - media after start -> accepted

### Copy/Paste Validation Commands

```bash
curl -sS "$RTMS_BASE_URL/api/health"
curl -sS "$RTMS_BASE_URL/api/pipeline/status"
```

Expected: JSON reporting a healthy service, and a pipeline status that shows the correct active sessions.
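
The mock/media probes in the checklist can be scripted in order. This sketch assumes your backend exposes test routes; the `/mock/media` and `/mock/event` paths, the JSON bodies, and `409` as the rejection status are hypothetical and should be adjusted to your service.

```bash
# POST JSON body $2 to path $1 and print only the HTTP status code.
post_status() {
  curl -sS -o /dev/null -w '%{http_code}' -X POST \
    -H 'Content-Type: application/json' -d "$2" "$RTMS_BASE_URL$1"
}

# $1 = label, $2 = expected status, $3 = actual status
check() {
  if [ "$2" = "$3" ]; then echo "PASS $1"; else echo "FAIL $1 (expected $2, got $3)"; fi
}

run_probes() {
  # Hypothetical payloads, routes, and rejection status.
  media='{"rtms_stream_id":"probe-stream","type":"audio"}'
  start='{"event":"meeting.rtms_started","payload":{"meeting_uuid":"probe-uuid","rtms_stream_id":"probe-stream"}}'

  check "media before start rejected" 409 "$(post_status /mock/media "$media")"
  check "start event acknowledged"    200 "$(post_status /mock/event "$start")"
  sleep 1   # activation may happen asynchronously after the 200 response
  check "media after start accepted"  200 "$(post_status /mock/media "$media")"
}
```

Call `run_probes` with `RTMS_BASE_URL` set, then query `/api/pipeline/status` again to confirm the start event marked the pipeline active.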

## 8) Fast Decision Tree

- **No media at all** -> lifecycle event not received or wrong webhook route.
- **Duplicate streams** -> delayed webhook response or no active-session guard.
- **Handshake/auth errors** -> wrong credential pair or wrong ID field (`meeting_uuid` vs `session_id`).
- **Frontend appears idle** -> backend-to-frontend bridge not connected, not an RTMS source issue.
