---
name: zoom-rtms
description: Reference skill for Zoom RTMS. Use after routing to a live-media workflow when processing real-time audio, video, chat, transcripts, screen share, or contact-center voice streams.
user-invocable: false
triggers:
  - "real-time media"
  - "rtms"
  - "live audio stream"
  - "live video stream"
  - "meeting transcription"
  - "raw audio"
  - "raw video"
  - "websocket media"
  - "live transcript"
  - "streaming audio"
  - "streaming video"
  - "meeting bot media"
  - "contact center voice media"
  - "participant video on"
  - "participant video off"
  - "single individual video stream"
---

# Zoom Realtime Media Streams (RTMS)

Background reference for live Zoom media pipelines. Prefer `build-zoom-bot` first, then use this skill for stream types, capabilities, and RTMS-specific implementation constraints.

This skill covers real-time access to live audio, video, transcript, chat, and screen share data from Zoom meetings, webinars, Video SDK sessions, and Zoom Contact Center Voice. RTMS uses a WebSocket-based protocol built on open standards and does not require a meeting bot to capture the media plane.

## Read This First (Critical)

RTMS is primarily a **backend media ingestion service**.

- Your backend receives and processes live media: **audio, video, screen share, chat, transcript**.
- RTMS is not a frontend UI SDK by itself.
- Processing is **event-triggered**: the backend waits for an RTMS start webhook event before it begins handling a stream.

A common optional architecture adds a frontend:

- Add a **Zoom App SDK** frontend for in-client UI/controls.
- Stream backend RTMS outputs to the frontend via **WebSocket** (or SSE, gRPC, queue workers, etc.).

Use RTMS for the media/data plane, and use frontend frameworks or Zoom Apps for presentation and user interaction.
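
One way to wire up the backend-to-frontend hop is Server-Sent Events. This is a minimal sketch using Node's built-in `http` module; the `/events` path and the helper names (`formatSse`, `broadcast`, `createRelayServer`) are hypothetical and not part of RTMS.

```javascript
const http = require('http');

// Open SSE responses, one per connected frontend client.
const subscribers = new Set();

// Hypothetical helper: serialize one event in the text/event-stream format.
function formatSse(eventName, data) {
  return `event: ${eventName}\ndata: ${JSON.stringify(data)}\n\n`;
}

// Hypothetical helper: push processed RTMS output to every subscriber.
function broadcast(eventName, data) {
  const frame = formatSse(eventName, data);
  for (const res of subscribers) res.write(frame);
}

// Hypothetical helper: the /events path is an assumption.
function createRelayServer() {
  return http.createServer((req, res) => {
    if (req.url !== '/events') {
      res.writeHead(404);
      res.end();
      return;
    }
    res.writeHead(200, {
      'Content-Type': 'text/event-stream',
      'Cache-Control': 'no-cache',
    });
    res.flushHeaders(); // Send headers now so the client sees the stream open
    subscribers.add(res);
    res.on('close', () => subscribers.delete(res));
  });
}
```

Call `createRelayServer().listen(port)` at startup, then call `broadcast('transcript', {...})` from your RTMS callbacks. The sketch has no authentication, which a real deployment would need before exposing meeting content.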

- **Official Documentation**: https://developers.zoom.us/docs/rtms/
- **SDK Reference (JS)**: https://zoom.github.io/rtms/js/
- **SDK Reference (Python)**: https://zoom.github.io/rtms/py/
- **Sample Repository**: https://github.com/zoom/rtms-samples

## Quick Links

**New to RTMS? Follow this path:**

1. **[Connection Architecture](concepts/connection-architecture.md)** - Two-phase WebSocket design
2. **[SDK Quickstart](examples/sdk-quickstart.md)** - Fastest way to receive media (recommended)
3. **[Manual WebSocket](examples/manual-websocket.md)** - Full protocol control without SDK
4. **[Media Types](references/media-types.md)** - Audio, video, transcript, chat, screen share

**Complete Implementation:**
- **[RTMS Bot](examples/rtms-bot.md)** - End-to-end bot implementation guide

**Reference:**
- **[Lifecycle Flow](concepts/lifecycle-flow.md)** - Complete webhook-to-streaming flow
- **[Data Types](references/data-types.md)** - All enums and constants
- **[Webhooks](references/webhooks.md)** - Event subscription details
- **[Environment Variables](references/environment-variables.md)** - Credential modes and runtime settings
- **[Quickstart Notes](references/quickstart.md)** - Secondary quickstart guide
- **Integrated Index** - See the section later in this file

**Having issues?**
- Connection fails -> [Common Issues](troubleshooting/common-issues.md)
- Duplicate connections -> [Webhook Gotchas](troubleshooting/common-issues.md#webhook-response-timing)
- No audio/video -> [Media Configuration](references/media-types.md)
- Start with preflight checks -> [5-Minute Runbook](RUNBOOK.md)

## Supported Products

| Product | Webhook Event | Payload ID | App Type |
|---------|--------------|------------|----------|
| **Meetings** | `meeting.rtms_started` / `meeting.rtms_stopped` | `meeting_uuid` | General App |
| **Webinars** | `webinar.rtms_started` / `webinar.rtms_stopped` | `meeting_uuid` (same!) | General App |
| **Video SDK** | `session.rtms_started` / `session.rtms_stopped` | `session_id` | Video SDK App |
| **Zoom Contact Center Voice** | Product-specific RTMS/ZCC Voice events | Product-specific stream/session identifiers | Contact Center / approved RTMS integration |

Once connected, all products share the same signaling/media socket model. Meetings, webinars, and Video SDK sessions use the start/stop webhooks listed in the table. Zoom Contact Center Voice uses the same transport model but has its own RTMS/ZCC Voice event family and product-specific event payloads.
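
The event-to-identifier mapping for the first three products can be normalized in one place. In this sketch `parseRtmsEvent` is a hypothetical helper, and it assumes `rtms_stream_id` is present in both start and stop payloads. Contact Center Voice is left out because its event names are product-specific.

```javascript
// Which payload field identifies the session for each product.
const ID_FIELD = {
  meeting: 'meeting_uuid',
  webinar: 'meeting_uuid', // Webinars reuse meeting_uuid
  session: 'session_id',   // Video SDK
};

// Hypothetical helper: returns null for events it does not recognize.
function parseRtmsEvent(event, payload) {
  const match = /^(meeting|webinar|session)\.rtms_(started|stopped)$/.exec(event);
  if (!match) return null;

  const [, product, action] = match;
  return {
    product,
    action,
    id: payload[ID_FIELD[product]],
    streamId: payload.rtms_stream_id, // Assumed present on start and stop
  };
}
```

Downstream code can then work with `id` and `streamId` without branching on the product.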

## RTMS Overview

RTMS is a data pipeline that gives your app access to live media from Zoom meetings, webinars, and Video SDK sessions **without participant bots**. Instead of having automated clients join meetings, use RTMS to collect media data directly from Zoom's infrastructure.

### What RTMS Provides

| Media Type | Format | Use Cases |
|------------|--------|-----------|
| **Audio** | PCM (L16), G.711, G.722, Opus | Transcription, voice analysis, recording |
| **Video** | H.264, JPG, PNG | Recording, AI vision, thumbnails, active participant selection |
| **Screen Share** | H.264, JPG, PNG | Content capture, slide extraction |
| **Transcript** | JSON text | Meeting notes, search, compliance |
| **Chat** | JSON text | Archive, sentiment analysis |

### March 2026 Protocol Changes

- **Zoom Contact Center Voice support**: RTMS now covers Contact Center Voice audio and transcript scenarios.
- **Transcript Language Identification (LID) control**: transcript media handshakes now support `src_language` and `enable_lid`. LID is enabled by default. Set `enable_lid: false` to force a fixed language.
- **Single individual video stream subscription**: RTMS can now stream one participant's camera feed at a time when `data_opt` is set to `VIDEO_SINGLE_INDIVIDUAL_STREAM`.
- **Graceful client-initiated shutdown**: backends can send `STREAM_CLOSE_REQ` over the signaling socket and wait for `STREAM_CLOSE_RESP`.
- **Media keep-alive tolerance increased**: the media socket keep-alive timeout is now **65 seconds**, up from 35 seconds.
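
The transcript language change comes down to two fields. A minimal sketch follows, where `buildTranscriptParams` is a hypothetical helper and nesting the fields under `media_params.transcript` is an assumption to confirm against the media parameter docs. The valid `src_language` values are not listed here, so the caller supplies one.

```javascript
// Hypothetical helper: omit srcLanguage to keep automatic language identification.
function buildTranscriptParams(srcLanguage) {
  const transcript =
    srcLanguage === undefined
      ? { enable_lid: true }                              // Default behavior
      : { src_language: srcLanguage, enable_lid: false }; // Fixed language

  // Assumption: transcript options live under media_params.transcript.
  return { media_params: { transcript } };
}
```

Setting both fields together avoids passing a fixed `src_language` while leaving LID on, which would still allow automatic language switching.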

### Two Approaches

| Approach | Best For | Complexity |
|----------|----------|------------|
| **SDK** (`@zoom/rtms`) | Most use cases | Low - handles WebSocket complexity |
| **Manual WebSocket** | Custom protocols, other languages | High - full protocol implementation |

## Prerequisites

- **Node.js 20.3.0+** (24 LTS recommended) for JavaScript SDK
- **Python 3.10+** for Python SDK
- Zoom General App (for meetings/webinars) or Video SDK App (for Video SDK) with RTMS feature enabled
- Webhook endpoint for RTMS events
- Server to receive WebSocket streams

> **Need RTMS access?** Post in [Zoom Developer Forum](https://devforum.zoom.us/) requesting RTMS access with your use case.

## Quick Start (SDK - Recommended)

```javascript
import rtms from "@zoom/rtms";

// RTMS start events for meetings, webinars, and Video SDK sessions
const RTMS_EVENTS = ["meeting.rtms_started", "webinar.rtms_started", "session.rtms_started"];

// Handle webhook events
rtms.onWebhookEvent(({ event, payload }) => {
  if (!RTMS_EVENTS.includes(event)) return;

  const client = new rtms.Client();

  client.onAudioData((data, timestamp, metadata) => {
    console.log(`Audio from ${metadata.userName}: ${data.length} bytes`);
  });

  client.onTranscriptData((data, timestamp, metadata) => {
    const text = data.toString('utf8');
    console.log(`${metadata.userName}: ${text}`);
  });

  client.onJoinConfirm((reason) => {
    console.log(`Joined session: ${reason}`);
  });

  // SDK handles all WebSocket connections automatically
  // Accepts both meeting_uuid and session_id transparently
  client.join(payload);
});
```

## Quick Start (Manual WebSocket)

For full control, or for languages without an SDK, implement the two-phase WebSocket protocol:

```javascript
const express = require('express');
const WebSocket = require('ws');
const crypto = require('crypto');

// For Video SDK, these hold the SDK Key and SDK Secret instead.
const CLIENT_ID = process.env.ZOOM_CLIENT_ID;
const CLIENT_SECRET = process.env.ZOOM_CLIENT_SECRET;

const RTMS_EVENTS = ['meeting.rtms_started', 'webinar.rtms_started', 'session.rtms_started'];

// Express is assumed as the webhook server
const app = express();
app.use(express.json());  // Populates req.body

// 1. Generate signature
// For meetings/webinars: uses meeting_uuid. For Video SDK: uses session_id.
function generateSignature(clientId, idValue, streamId, clientSecret) {
  const message = `${clientId},${idValue},${streamId}`;
  return crypto.createHmac('sha256', clientSecret).update(message).digest('hex');
}

// 2. Handle webhook
app.post('/webhook', (req, res) => {
  res.status(200).send();  // CRITICAL: Respond immediately!

  const { event, payload } = req.body;
  if (RTMS_EVENTS.includes(event)) {
    connectToRTMS(payload);
  }
});

// 3. Connect to signaling WebSocket
function connectToRTMS(payload) {
  const { server_urls, rtms_stream_id } = payload;
  // meeting_uuid for meetings/webinars, session_id for Video SDK
  const idValue = payload.meeting_uuid || payload.session_id;
  const signature = generateSignature(CLIENT_ID, idValue, rtms_stream_id, CLIENT_SECRET);

  const signalingWs = new WebSocket(server_urls);

  signalingWs.on('open', () => {
    signalingWs.send(JSON.stringify({
      msg_type: 1,  // Handshake request
      protocol_version: 1,
      meeting_uuid: idValue,
      rtms_stream_id,
      signature,
      media_type: 9  // AUDIO(1) | TRANSCRIPT(8)
    }));
  });

  // An unhandled 'error' event would crash the process
  signalingWs.on('error', (err) => console.error('Signaling error:', err));

  // ... handle responses, connect to media WebSocket
}

app.listen(process.env.PORT || 8080);  // PORT and 8080 are assumed defaults
```

**See**: [Manual WebSocket Guide](examples/manual-websocket.md) for complete implementation.

## Media Type Bitmask

Combine types with bitwise OR:

| Type | Value | Description |
|------|-------|-------------|
| Audio | 1 | PCM audio samples |
| Video | 2 | H.264/JPG video frames |
| Screen Share | 4 | **Separate from video!** |
| Transcript | 8 | Real-time speech-to-text |
| Chat | 16 | In-meeting chat messages |
| All | 32 | All media types |

**Example**: Audio + Transcript = `1 | 8` = `9`. `All` (32) is a flag of its own, not the OR of the other five values (31).
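
A small sketch of building and inspecting a mask from the table values. `combine` and `includesType` are hypothetical helpers, and treating the `All` flag as covering every type follows the table's description.

```javascript
const MEDIA = { AUDIO: 1, VIDEO: 2, SHARE: 4, TRANSCRIPT: 8, CHAT: 16, ALL: 32 };

// Hypothetical helper: OR the requested flags into a single mask.
function combine(...types) {
  return types.reduce((mask, type) => mask | type, 0);
}

// Hypothetical helper: true if the type's bit or the ALL bit is set.
function includesType(mask, type) {
  return (mask & (type | MEDIA.ALL)) !== 0;
}

const mask = combine(MEDIA.AUDIO, MEDIA.TRANSCRIPT);
console.log(mask);                                   // 9
console.log(includesType(mask, MEDIA.VIDEO));        // false
console.log(includesType(MEDIA.VIDEO, MEDIA.SHARE)); // false (share is separate)
```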

## Critical Gotchas

| Issue | Solution |
|-------|----------|
| **Only 1 connection allowed** | New connections kick out existing ones. Track active sessions! |
| **Respond 200 immediately** | If webhook delays, Zoom retries creating duplicate connections |
| **Heartbeat mandatory** | Respond to msg_type 12 with msg_type 13, or connection dies |
| **Reconnection is YOUR job** | RTMS doesn't auto-reconnect. Media keep-alive tolerance is now about **65s**; signaling remains around **60s** |
| **Transcript language drift** | Use `src_language` plus `enable_lid: false` when you want fixed-language transcription instead of automatic language switching |
| **Single participant video only** | `VIDEO_SINGLE_INDIVIDUAL_STREAM` supports one participant at a time. A new `VIDEO_SUBSCRIPTION_REQ` overrides the previous selection |
| **Graceful close is explicit now** | Use `STREAM_CLOSE_REQ` / `STREAM_CLOSE_RESP` when your backend wants to terminate the stream cleanly |
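
The graceful close exchange can be sketched as a request that waits for its acknowledgment. `closeStreamGracefully` is a hypothetical helper that expects a `ws`-style socket. The numeric message types are passed in (look them up in [Data Types](references/data-types.md)), and the request body and 5-second timeout are assumptions.

```javascript
// Hypothetical helper: resolves true if STREAM_CLOSE_RESP arrived, false on timeout.
function closeStreamGracefully(signalingWs, streamId, msgTypes, timeoutMs = 5000) {
  return new Promise((resolve) => {
    const finish = (acknowledged) => {
      clearTimeout(timer);
      signalingWs.off('message', onMessage);
      signalingWs.close();
      resolve(acknowledged);
    };

    const onMessage = (raw) => {
      const msg = JSON.parse(raw.toString());
      if (msg.msg_type === msgTypes.STREAM_CLOSE_RESP) finish(true);
    };

    // Assumed timeout: close anyway if no response arrives.
    const timer = setTimeout(() => finish(false), timeoutMs);

    // Listen before sending so a fast response is not missed.
    signalingWs.on('message', onMessage);
    signalingWs.send(JSON.stringify({
      msg_type: msgTypes.STREAM_CLOSE_REQ,
      rtms_stream_id: streamId, // Assumed request field
    }));
  });
}
```

Keep your heartbeat listener attached while waiting, since this helper only watches for the close response.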

## Environment Variables

### SDK Environment Variables

```bash
# Required - Authentication
ZM_RTMS_CLIENT=your_client_id          # Zoom OAuth Client ID
ZM_RTMS_SECRET=your_client_secret      # Zoom OAuth Client Secret

# Optional - Webhook server
ZM_RTMS_PORT=8080                      # Default: 8080
ZM_RTMS_PATH=/webhook                  # Default: /

# Optional - Logging
ZM_RTMS_LOG_LEVEL=info                 # error, warn, info, debug, trace
ZM_RTMS_LOG_FORMAT=progressive         # progressive or json
ZM_RTMS_LOG_ENABLED=true
```

### Manual Implementation Variables

```bash
ZOOM_CLIENT_ID=your_client_id
ZOOM_CLIENT_SECRET=your_client_secret
ZOOM_SECRET_TOKEN=your_webhook_token   # For webhook validation
```
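
A sketch of how `ZOOM_SECRET_TOKEN` is typically used, assuming Zoom's general webhook conventions: an `endpoint.url_validation` challenge carrying a `plainToken`, and an `x-zm-signature` header computed over `v0:{timestamp}:{body}`. The helper names are hypothetical; confirm the details in [Webhooks](references/webhooks.md).

```javascript
const crypto = require('crypto');

function hmacHex(secret, message) {
  return crypto.createHmac('sha256', secret).update(message).digest('hex');
}

// Hypothetical helper: JSON body to return for an endpoint.url_validation event.
function urlValidationResponse(plainToken, secretToken) {
  return { plainToken, encryptedToken: hmacHex(secretToken, plainToken) };
}

// Hypothetical helper: header names and the v0 format are assumed conventions.
function hasValidSignature(headers, rawBody, secretToken) {
  const message = `v0:${headers['x-zm-request-timestamp']}:${rawBody}`;
  const expected = Buffer.from(`v0=${hmacHex(secretToken, message)}`);
  const received = Buffer.from(headers['x-zm-signature'] || '');

  // timingSafeEqual throws on a length mismatch, so compare lengths first.
  return expected.length === received.length && crypto.timingSafeEqual(expected, received);
}
```

Under these assumptions, the validation challenge needs a JSON body rather than an empty 200, so handle it before the generic immediate response.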

## Zoom App Setup

### For Meetings and Webinars (General App)

1. Go to [marketplace.zoom.us](https://marketplace.zoom.us) -> Develop -> Build App
2. Choose **General App** -> **User-Managed**
3. Features -> Access -> **Enable Event Subscription**
4. Add Events -> Search "rtms" -> Select:
   - `meeting.rtms_started`
   - `meeting.rtms_stopped`
   - `webinar.rtms_started` (if using webinars)
   - `webinar.rtms_stopped` (if using webinars)
5. Scopes -> Add Scopes -> Search "rtms" -> Add:
   - `meeting:read:meeting_audio`
   - `meeting:read:meeting_video`
   - `meeting:read:meeting_transcript`
   - `meeting:read:meeting_chat`
   - `webinar:read:webinar_audio` (if using webinars)
   - `webinar:read:webinar_video` (if using webinars)
   - `webinar:read:webinar_transcript` (if using webinars)
   - `webinar:read:webinar_chat` (if using webinars)

### For Video SDK (Video SDK App)

1. Go to [marketplace.zoom.us](https://marketplace.zoom.us) -> Develop -> Build App
2. Choose **Video SDK App**
3. Use your SDK Key and SDK Secret (not OAuth Client ID/Secret)
4. Add Events:
   - `session.rtms_started`
   - `session.rtms_stopped`

## Sample Repositories

### Official Samples

| Repository | Description |
|------------|-------------|
| [rtms-samples](https://github.com/zoom/rtms-samples) | RTMSManager, boilerplates, AI samples |
| [rtms-quickstart-js](https://github.com/zoom/rtms-quickstart-js) | JavaScript SDK quickstart |
| [rtms-quickstart-py](https://github.com/zoom/rtms-quickstart-py) | Python SDK quickstart |
| [rtms-sdk-cpp](https://github.com/zoom/rtms-sdk-cpp) | C++ SDK |
| [zoom-rtms](https://github.com/zoom/rtms) | Main SDK repository |

### AI Integration Samples

| Sample | Description |
|--------|-------------|
| [rtms-meeting-assistant-starter-kit](https://github.com/zoom/rtms-meeting-assistant-starter-kit) | AI meeting assistant with summaries |
| [arlo-meeting-assistant](https://github.com/zoom/arlo-meeting-assistant) | Production meeting assistant with DB |
| [videosdk-rtms-transcribe-audio](https://github.com/zoom/videosdk-rtms-transcribe-audio) | Whisper transcription |

## Complete Documentation

### Concepts
- **[Connection Architecture](concepts/connection-architecture.md)** - Two-phase WebSocket design
- **[Lifecycle Flow](concepts/lifecycle-flow.md)** - Webhook to streaming flow

### Examples
- **[SDK Quickstart](examples/sdk-quickstart.md)** - Using @zoom/rtms SDK
- **[Manual WebSocket](examples/manual-websocket.md)** - Raw protocol implementation
- **[RTMS Bot](examples/rtms-bot.md)** - Complete bot implementation guide
- **[AI Integration](examples/ai-integration.md)** - Transcription and analysis patterns

### References
- **[Media Types](references/media-types.md)** - Audio, video, transcript, chat, screen share
- **[Data Types](references/data-types.md)** - All enums and constants
- **[Connection](references/connection.md)** - WebSocket protocol details
- **[Webhooks](references/webhooks.md)** - Event subscription

### Troubleshooting
- **[Common Issues](troubleshooting/common-issues.md)** - FAQ and solutions

## Resources

- **Official docs**: https://developers.zoom.us/docs/rtms/
- **Data types**: https://developers.zoom.us/docs/rtms/data-types/
- **Media params**: https://developers.zoom.us/docs/rtms/media-parameter-definition/
- **Developer forum**: https://devforum.zoom.us/

---

**Need help?** Start with the Integrated Index section below for complete navigation.

---

## Integrated Index

_This section was migrated from `SKILL.md`._

RTMS provides real-time access to live audio, video, transcript, chat, and screen share from Zoom meetings, webinars, and Video SDK sessions.

## Critical Positioning

Treat RTMS as a **backend service** for receiving and processing media streams.

- Backend role: ingest audio/video/share/chat/transcript, run AI/analytics, persist/forward data.
- Optional frontend role: a Zoom App SDK app or web dashboard that consumes processed stream data from the backend (over WebSocket, SSE, or another transport).
- Kickoff model: the backend waits for an RTMS start webhook event, then starts stream processing.

Do not model RTMS as a frontend-only SDK.

## Quick Start Path

**If you're new to RTMS, follow this order:**

1. **Run preflight checks first** -> [RUNBOOK.md](RUNBOOK.md)

2. **Understand the architecture** -> [concepts/connection-architecture.md](concepts/connection-architecture.md)
   - Two-phase WebSocket: Signaling + Media
   - Why RTMS doesn't use bots

3. **Choose your approach** -> SDK or Manual
   - SDK (recommended): [examples/sdk-quickstart.md](examples/sdk-quickstart.md)
   - Manual WebSocket: [examples/manual-websocket.md](examples/manual-websocket.md)

4. **Understand the lifecycle** -> [concepts/lifecycle-flow.md](concepts/lifecycle-flow.md)
   - Webhook -> Signaling -> Media -> Streaming

5. **Configure media types** -> [references/media-types.md](references/media-types.md)
   - Audio, video, transcript, chat, screen share

6. **Troubleshoot issues** -> [troubleshooting/common-issues.md](troubleshooting/common-issues.md)
   - Connection problems, duplicate webhooks, missing data

---

## Documentation Structure

```
rtms/
├── SKILL.md                           # This file - overview and navigation guide
├── RUNBOOK.md                         # 5-minute preflight checks
│
├── concepts/                          # Core architectural patterns
│   ├── connection-architecture.md     # Two-phase WebSocket design
│   └── lifecycle-flow.md              # Webhook to streaming flow
│
├── examples/                          # Complete working code
│   ├── sdk-quickstart.md              # Using @zoom/rtms SDK
│   ├── manual-websocket.md            # Raw protocol implementation
│   ├── rtms-bot.md                    # Complete RTMS bot implementation
│   └── ai-integration.md              # Transcription and analysis
│
├── references/                        # Reference documentation
│   ├── media-types.md                 # Audio, video, transcript, chat, share
│   ├── data-types.md                  # All enums and constants
│   ├── connection.md                  # WebSocket protocol details
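│   ├── webhooks.md                    # Event subscription
│   ├── environment-variables.md       # Credential modes and runtime settings
│   └── quickstart.md                  # Secondary quickstart guide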
│
└── troubleshooting/                   # Problem solving guides
    └── common-issues.md               # FAQ and solutions
```

---

## By Use Case

### I want to get meeting transcripts
1. [SDK Quickstart](examples/sdk-quickstart.md) - Fastest approach
2. [Media Types](references/media-types.md#transcript) - Transcript configuration
3. [AI Integration](examples/ai-integration.md) - Whisper, Deepgram, AssemblyAI

### I want to record meetings
1. [Media Types](references/media-types.md) - Audio + Video configuration
2. [SDK Quickstart](examples/sdk-quickstart.md) - Receiving media
3. [AI Integration](examples/ai-integration.md#audio-recording) - Gap-filled recording

### I want to build an AI meeting assistant
1. [AI Integration](examples/ai-integration.md) - Complete patterns
2. [SDK Quickstart](examples/sdk-quickstart.md) - Media ingestion
3. [Lifecycle Flow](concepts/lifecycle-flow.md) - Event handling

### I want to build a complete RTMS bot
1. [RTMS Bot](examples/rtms-bot.md) - **Complete implementation guide**
2. [Lifecycle Flow](concepts/lifecycle-flow.md) - Webhook to streaming flow
3. [Connection Architecture](concepts/connection-architecture.md) - Two-phase design

### I need full protocol control
1. [Manual WebSocket](examples/manual-websocket.md) - **START HERE**
2. [Connection Architecture](concepts/connection-architecture.md) - Two-phase design
3. [Data Types](references/data-types.md) - All message types and enums
4. [Connection](references/connection.md) - Protocol details

### I'm getting connection errors
1. [Common Issues](troubleshooting/common-issues.md) - Diagnostic checklist
2. [Connection Architecture](concepts/connection-architecture.md) - Verify flow
3. [Webhooks](references/webhooks.md) - Validation and timing

### I want to understand the architecture
1. [Connection Architecture](concepts/connection-architecture.md) - Two-phase WebSocket
2. [Lifecycle Flow](concepts/lifecycle-flow.md) - Complete flow diagram
3. [Data Types](references/data-types.md) - Protocol constants

---

## By Product

### I'm building for Zoom Meetings
- Standard RTMS setup. Webhook event: `meeting.rtms_started`. Uses General App with OAuth.
- Start with [SDK Quickstart](examples/sdk-quickstart.md) or [Manual WebSocket](examples/manual-websocket.md).

### I'm building for Zoom Webinars
- Same as meetings, but webhook event is `webinar.rtms_started`. Payload still uses `meeting_uuid` (NOT `webinar_uuid`).
- Add webinar scopes and event subscriptions. See [Webhooks](references/webhooks.md).
- Only **panelist** streams are confirmed available. Attendees may not be available as individual streams.

### I'm building for Zoom Video SDK
- Webhook event: `session.rtms_started`. Payload uses `session_id` (NOT `meeting_uuid`).
- Requires a **Video SDK App** with SDK Key/Secret (not OAuth Client ID/Secret).
- Once connected, the protocol is **identical** to meetings.
- See [Webhooks](references/webhooks.md) for payload details.

---

## Key Documents

### 1. Connection Architecture (CRITICAL)
**[concepts/connection-architecture.md](concepts/connection-architecture.md)**

RTMS uses **two separate WebSocket connections**:
- **Signaling WebSocket**: Authentication, control, heartbeats
- **Media WebSocket**: Actual audio/video/transcript data
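
The hand-off between the two sockets might look like the sketch below. `attachMediaPhase` and `openSocket` are hypothetical, and the message type numbers, the `status_code` check, and the `media_server.server_urls.all` path are assumptions to verify against [Connection](references/connection.md) and [Data Types](references/data-types.md).

```javascript
// Assumed message type values; verify against the data types reference.
const MSG = { SIGNALING_RESP: 2, MEDIA_REQ: 3, MEDIA_RESP: 4, CLIENT_READY_ACK: 7 };

// Hypothetical helper. openSocket(url) returns a ws-style socket.
function attachMediaPhase(signalingWs, openSocket, session) {
  signalingWs.on('message', (raw) => {
    const msg = JSON.parse(raw.toString());
    // Assumption: status_code 0 means the handshake succeeded.
    if (msg.msg_type !== MSG.SIGNALING_RESP || msg.status_code !== 0) return;

    // Phase 2: open the media socket at the URL signaling returned (assumed path).
    const mediaWs = openSocket(msg.media_server.server_urls.all);

    mediaWs.on('open', () => {
      mediaWs.send(JSON.stringify({
        msg_type: MSG.MEDIA_REQ,
        protocol_version: 1,
        meeting_uuid: session.id,
        rtms_stream_id: session.streamId,
        signature: session.signature, // Same HMAC format as signaling
        media_type: session.mediaType,
      }));
    });

    mediaWs.on('message', (mediaRaw) => {
      const reply = JSON.parse(mediaRaw.toString());
      if (reply.msg_type === MSG.MEDIA_RESP && reply.status_code === 0) {
        // Readiness is reported on the signaling (control) socket.
        signalingWs.send(JSON.stringify({
          msg_type: MSG.CLIENT_READY_ACK,
          rtms_stream_id: session.streamId,
        }));
      }
    });
  });
}
```

With the `ws` package, pass `(url) => new WebSocket(url)` as `openSocket`. Injecting it keeps the handshake logic testable without a network.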

### 2. SDK vs Manual (DECISION POINT)
**[examples/sdk-quickstart.md](examples/sdk-quickstart.md)** vs **[examples/manual-websocket.md](examples/manual-websocket.md)**

| SDK | Manual |
|-----|--------|
| Handles WebSocket complexity | Full protocol control |
| Automatic reconnection | DIY reconnection |
| Less code | More code |
| Best for most use cases | Best for custom requirements |
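
For the manual path, DIY reconnection could combine a silence check with capped exponential backoff. In this sketch the helper names, retry counts, and delays are hypothetical, and using the approximate keep-alive windows (60s signaling, 65s media) as silence thresholds is an assumption.

```javascript
// Approximate keep-alive windows, used here as assumed silence thresholds.
const KEEP_ALIVE_MS = { signaling: 60000, media: 65000 };

// Hypothetical helper: true if nothing has arrived within the window.
function isStale(socketKind, lastMessageAt, now = Date.now()) {
  return now - lastMessageAt > KEEP_ALIVE_MS[socketKind];
}

// Hypothetical helper: baseMs, 2*baseMs, 4*baseMs, ... capped at maxMs.
function backoffDelay(attempt, baseMs = 1000, maxMs = 30000) {
  return Math.min(baseMs * 2 ** attempt, maxMs);
}

// Hypothetical helper: retry connect() until it resolves or attempts run out.
async function reconnect(connect, maxAttempts = 5, baseMs = 1000) {
  for (let attempt = 0; ; attempt++) {
    try {
      return await connect();
    } catch (err) {
      if (attempt + 1 >= maxAttempts) throw err;
      const delay = backoffDelay(attempt, baseMs);
      await new Promise((resolve) => setTimeout(resolve, delay));
    }
  }
}
```

Stop retrying once the matching `rtms_stopped` webhook arrives, because there is no longer a stream to rejoin.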

### 3. Critical Gotchas (MOST COMMON ISSUES)
**[troubleshooting/common-issues.md](troubleshooting/common-issues.md)**

1. **Respond 200 immediately** - Delayed webhook responses cause duplicates
2. **Only 1 connection per stream** - A new connection kicks out the existing one
3. **Heartbeat required** - Respond to every keep-alive or the connection is closed
4. **Track active sessions** - Prevent duplicate join attempts
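
Session tracking can be as small as a map keyed by `rtms_stream_id`. This is a minimal single-process sketch; `startStream`, `stopStream`, and the `close()` method on whatever `connect()` returns are hypothetical.

```javascript
// rtms_stream_id -> connection handle
const activeStreams = new Map();

// Hypothetical helper: ignores retried webhooks for a stream already joined.
function startStream(streamId, connect) {
  if (activeStreams.has(streamId)) return false;
  activeStreams.set(streamId, connect());
  return true;
}

// Hypothetical helper: call on the matching rtms_stopped event.
function stopStream(streamId) {
  const connection = activeStreams.get(streamId);
  if (!connection) return false;
  activeStreams.delete(streamId);
  connection.close(); // Assumed method on the handle
  return true;
}
```

An in-memory map only protects one process. If several instances receive webhooks, the same check needs a shared store.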

---

## Key Learnings

### Critical Discoveries

1. **Two-Phase WebSocket Design**
   - Signaling: Control plane (handshake, heartbeat, start/stop)
   - Media: Data plane (audio, video, transcript, chat, share)
   - See: [Connection Architecture](concepts/connection-architecture.md)

2. **Webhook Response Timing**
   - MUST respond 200 BEFORE any processing
   - Delayed response -> Zoom retries -> duplicate connections
   - See: [Common Issues](troubleshooting/common-issues.md#webhook-response-timing)

3. **Heartbeat is Mandatory**
   - Signaling: Receive msg_type 12, respond with msg_type 13
   - Media: Same pattern
   - Failure to respond = connection closed
   - See: [Connection](references/connection.md#heartbeat)

4. **Signature Generation**
   - Format: `HMAC-SHA256(clientSecret, "clientId,meetingUuid,streamId")`
   - For Video SDK, use `session_id` in place of `meetingUuid`
   - Webinars still use `meeting_uuid` (not `webinar_uuid`)
   - Required for both signaling and media handshakes
   - See: [Manual WebSocket](examples/manual-websocket.md#signature-generation)

5. **Media Types are Bitmasks**
   - Audio=1, Video=2, Share=4, Transcript=8, Chat=16, All=32
   - Combine with OR: Audio+Transcript = 1|8 = 9
   - See: [Media Types](references/media-types.md)

6. **Screen Share is SEPARATE from Video**
   - Different msg_type (16 for screen share, 15 for video)
   - Different media flag (4 for screen share, 2 for video)
   - Must subscribe separately
   - See: [Media Types](references/media-types.md#screen-share)
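
The heartbeat rule and the video/screen share split can both live in one message router. A minimal sketch: `routeMessage` and the handler names are hypothetical, and echoing the request's `timestamp` in the heartbeat reply is an assumption to check in [Connection](references/connection.md#heartbeat).

```javascript
const MSG_TYPE = { KEEP_ALIVE_REQ: 12, KEEP_ALIVE_RESP: 13, VIDEO: 15, SCREEN_SHARE: 16 };

// Hypothetical helper: usable on both the signaling and media sockets.
function routeMessage(ws, raw, handlers = {}) {
  const msg = JSON.parse(raw.toString());

  switch (msg.msg_type) {
    case MSG_TYPE.KEEP_ALIVE_REQ:
      // Reply right away; echoing the timestamp is an assumption.
      ws.send(JSON.stringify({
        msg_type: MSG_TYPE.KEEP_ALIVE_RESP,
        timestamp: msg.timestamp,
      }));
      break;
    case MSG_TYPE.VIDEO:
      handlers.onVideo?.(msg);
      break;
    case MSG_TYPE.SCREEN_SHARE:
      handlers.onScreenShare?.(msg);
      break;
    default:
      handlers.onOther?.(msg);
  }
}
```

Attach it with `ws.on('message', (raw) => routeMessage(ws, raw, handlers))` on each socket, and keep the handlers fast so heavy media work does not delay heartbeat replies.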

---

## Quick Reference

### "Connection fails"
-> [Common Issues](troubleshooting/common-issues.md)

### "Duplicate connections"
-> [Webhook timing](troubleshooting/common-issues.md#webhook-response-timing)

### "No audio/video data"
-> [Media Types](references/media-types.md) - Check configuration

### "How do I implement manually?"
-> [Manual WebSocket](examples/manual-websocket.md)

### "What message types exist?"
-> [Data Types](references/data-types.md)

### "How do I integrate AI?"
-> [AI Integration](examples/ai-integration.md)

---

## Document Version

Based on **Zoom RTMS SDK v1.x** and official documentation as of 2026.

---

**Happy coding!**

Remember: Start with [SDK Quickstart](examples/sdk-quickstart.md) for the fastest path, or [Manual WebSocket](examples/manual-websocket.md) if you need full control.
