# RTMS Connection Architecture

RTMS uses a **two-phase WebSocket design** that separates the control plane (signaling) from the data plane (media).

## Overview

> **Multi-Product Note**: The two-phase WebSocket design described here is **identical** for all RTMS products (meetings, webinars, and Video SDK sessions). The only difference is the initial webhook event name and payload ID field. Once connected, the signaling and media protocols are the same.

```
┌─────────────────────────────────────────────────────────────┐
│                    Zoom Meeting                             │
└─────────────────────────────────────────────────────────────┘
                              │
                              ▼
┌─────────────────────────────────────────────────────────────┐
│                    Zoom RTMS Backend                        │
│  ┌─────────────────────┐    ┌─────────────────────────────┐ │
│  │  Signaling Server   │    │     Media Server            │ │
│  │  (Control Plane)    │    │     (Data Plane)            │ │
│  └──────────┬──────────┘    └──────────────┬──────────────┘ │
└─────────────┼──────────────────────────────┼────────────────┘
              │                              │
              ▼                              ▼
┌─────────────────────────────────────────────────────────────┐
│                      Your Server                            │
│  ┌─────────────────────┐    ┌─────────────────────────────┐ │
│  │  Signaling Socket   │    │     Media Socket            │ │
│  │  - Handshake        │    │     - Audio data            │ │
│  │  - Start/Stop       │    │     - Video data            │ │
│  │  - Heartbeat        │    │     - Transcript            │ │
│  └─────────────────────┘    └─────────────────────────────┘ │
└─────────────────────────────────────────────────────────────┘
```

## Two-Phase Design

### Phase 1: Signaling WebSocket (Control Plane)

**Purpose**: Authentication, session control, heartbeats

| Responsibility | Description |
|----------------|-------------|
| Authentication | Validate signature, establish session |
| Media Server Discovery | Return media server URLs in the handshake response |
| Stream Control | Start/stop streaming commands |
| Heartbeat | Keep connection alive (msg_type 12/13) |
| Event Notifications | Participant join/leave, sharing start/stop |

**URL Source**: From `server_urls` in webhook payload

**Message Flow**:
```
Client                          Signaling Server
  │                                    │
  │──── Handshake Request (1) ────────>│
  │<─── Handshake Response (2) ────────│  <- Contains media_server.server_urls
  │                                    │
  │──── Client Ready (7) ─────────────>│  <- After media handshake complete
  │                                    │
  │<─── Keep Alive Request (12) ───────│
  │──── Keep Alive Response (13) ─────>│
  │                                    │
```
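
The server-to-client half of this flow can be sketched as a small dispatcher. This is a minimal sketch, assuming signaling messages arrive as JSON text; `handleSignalingMessage`, `send`, and `connectMedia` are hypothetical names, not part of any Zoom API.

```javascript
// Message types taken from the signaling flow diagram
const SIGNALING_MSG = {
  HANDSHAKE_RESPONSE: 2,
  KEEP_ALIVE_REQUEST: 12,
  KEEP_ALIVE_RESPONSE: 13
};

// Hypothetical helper. `send` writes a string to the signaling socket;
// `connectMedia` starts Phase 2 with the discovered URLs.
function handleSignalingMessage(raw, { send, connectMedia }) {
  const msg = JSON.parse(String(raw)); // Assumption: messages are JSON text

  switch (msg.msg_type) {
    case SIGNALING_MSG.HANDSHAKE_RESPONSE: {
      const urls = msg.media_server?.server_urls;
      if (!urls) throw new Error('Handshake response has no media server URLs');
      // Client Ready (7) is not sent here: it waits for the media handshake
      connectMedia(urls);
      break;
    }
    case SIGNALING_MSG.KEEP_ALIVE_REQUEST:
      // Echo the request timestamp back to keep the connection open
      send(JSON.stringify({
        msg_type: SIGNALING_MSG.KEEP_ALIVE_RESPONSE,
        timestamp: msg.timestamp
      }));
      break;
    default:
      break; // Event notifications and other types are ignored in this sketch
  }
}
```

Passing `send` and `connectMedia` in as callbacks keeps the protocol logic testable without a live socket.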

### Phase 2: Media WebSocket (Data Plane)

**Purpose**: Delivery of audio, video, transcript, chat, and screen share data

| Responsibility | Description |
|----------------|-------------|
| Media Configuration | Set audio/video parameters (codec, resolution, fps) |
| Media Streaming | Receive binary media data |
| Heartbeat | Keep connection alive (msg_type 12/13) |

**URL Source**: From signaling handshake response (`media_server.server_urls.all`)

**Message Flow**:
```
Client                          Media Server
  │                                    │
  │──── Media Handshake Request (3) ──>│  <- With media_params
  │<─── Media Handshake Response (4) ──│
  │                                    │
  │<─── Audio Data (14) ───────────────│
  │<─── Video Data (15) ───────────────│
  │<─── Screen Share Data (16) ────────│
  │<─── Transcript Data (17) ──────────│
  │<─── Chat Data (18) ────────────────│
  │                                    │
  │<─── Keep Alive Request (12) ───────│
  │──── Keep Alive Response (13) ─────>│
  │                                    │
```
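
One detail that is easy to miss: the media handshake response (4) arrives on the media socket, but Client Ready (7) goes out on the **signaling** socket. A minimal sketch of that routing, assuming JSON messages; `handleMediaMessage` and its callbacks are hypothetical, and the `rtms_stream_id` field in the Client Ready payload is an assumption.

```javascript
// Data message types taken from the media flow diagram
const MEDIA_KINDS = {
  14: 'audio',
  15: 'video',
  16: 'screenShare',
  17: 'transcript',
  18: 'chat'
};

// Hypothetical helper that routes one message from the media socket
function handleMediaMessage(raw, { streamId, sendMedia, sendSignaling, onData }) {
  const msg = JSON.parse(String(raw)); // Assumption: messages are JSON text

  if (msg.msg_type === 4) {
    // Media handshake done: report readiness on the signaling socket.
    // Assumption: the Client Ready payload carries rtms_stream_id.
    sendSignaling(JSON.stringify({ msg_type: 7, rtms_stream_id: streamId }));
    return;
  }

  if (msg.msg_type === 12) {
    // Heartbeats are answered on the socket that received them
    sendMedia(JSON.stringify({ msg_type: 13, timestamp: msg.timestamp }));
    return;
  }

  const kind = MEDIA_KINDS[msg.msg_type];
  if (kind) onData(kind, msg); // Decoding the payload is left to the caller
}
```

A production handler would also check that the handshake succeeded before sending Client Ready; that check is omitted here because the response's status fields are not covered on this page.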

## Why Two Connections?

| Benefit | Explanation |
|---------|-------------|
| **Separation of Concerns** | Control logic doesn't interfere with media streaming |
| **Independent Scaling** | Signaling and media servers scale differently |
| **Fault Isolation** | Media reconnection doesn't require re-auth |
| **Split Mode Support** | Each media type can have its own connection |

## Connection Modes

### Split Mode (Recommended)

Each media type gets its own dedicated WebSocket connection:

```
Signaling WS ─────┬───> Audio WS
                  ├───> Video WS
                  ├───> Transcript WS
                  └───> Screen Share WS
```

**Advantages**:
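- Independent reconnection per media type
- Better reliability: the other media types keep streaming while one reconnects
- Fault isolation: a failure is confined to a single socket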

### Unified Mode

One media WebSocket for all media types:

```
Signaling WS ─────> Media WS (all types)
```

**When to use**:
- Real-time audio+video muxing where sync matters
- Simpler implementation for small projects
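
The choice between the two modes comes down to how many media sockets you open. A minimal sketch that uses the media URL from the signaling handshake response (`media_server.server_urls.all`); `planMediaConnections` is a hypothetical helper.

```javascript
// Hypothetical helper: list the media sockets to open for a given mode
function planMediaConnections(mode, serverUrls, mediaTypes) {
  if (mode === 'unified') {
    // One socket carries every requested media type
    return [{ url: serverUrls.all, types: [...mediaTypes] }];
  }

  if (mode === 'split') {
    // One socket per media type.
    return mediaTypes.map((type) => ({ url: serverUrls.all, types: [type] }));
  }

  throw new Error(`Unknown connection mode: ${mode}`);
}
```

Each entry in the returned list maps to one WebSocket with its own media handshake and heartbeat handling.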

## Signature Generation

Both signaling and media handshakes require HMAC-SHA256 signature:

```javascript
// For meetings and webinars: use meeting_uuid
const message = `${clientId},${meetingUuid},${streamId}`;
// For Video SDK: use session_id
const message = `${clientId},${sessionId},${streamId}`;

// Generic approach: use whichever ID is present
const idValue = payload.meeting_uuid || payload.session_id;
const message = `${clientId},${idValue},${streamId}`;
const signature = crypto.createHmac('sha256', clientSecret)
  .update(message)
  .digest('hex');
```

> **Important**: Webinars use `meeting_uuid` (not `webinar_uuid`). Video SDK uses `session_id`.

**Components**:
- `clientId`: OAuth Client ID (General App) or SDK Key (Video SDK App)
- `meetingUuid` / `sessionId`: From webhook payload (`meeting_uuid` for meetings/webinars, `session_id` for Video SDK)
- `streamId`: From webhook payload (`rtms_stream_id`)
- `clientSecret`: OAuth Client Secret (General App) or SDK Secret (Video SDK App)
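
A missing component fails quietly: a template literal turns `undefined` into the text `"undefined"`, which still yields a well-formed but wrong signature. A minimal sketch that checks the components first; `createRtmsSignature` is a hypothetical name.

```javascript
const { createHmac } = require('crypto');

// Hypothetical helper: validate the components, then sign them
function createRtmsSignature(payload, { clientId, clientSecret }) {
  // meeting_uuid for meetings and webinars, session_id for Video SDK
  const idValue = payload.meeting_uuid || payload.session_id;
  const streamId = payload.rtms_stream_id;

  const parts = { clientId, clientSecret, idValue, streamId };
  for (const [name, value] of Object.entries(parts)) {
    if (!value) throw new Error(`Cannot sign handshake: missing ${name}`);
  }

  return createHmac('sha256', clientSecret)
    .update(`${clientId},${idValue},${streamId}`)
    .digest('hex');
}
```

Because the signed message contains no timestamp or nonce, the same inputs produce the same value for the signaling and media handshakes.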

## Heartbeat Protocol

**CRITICAL**: Both connections require heartbeat responses.

When you receive `msg_type: 12` (Keep Alive Request):

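```javascript
ws.on('message', (data) => {
  const receivedMessage = JSON.parse(data.toString());
  if (receivedMessage.msg_type !== 12) return;
  // Immediately respond with msg_type: 13, echoing the request timestamp
  ws.send(JSON.stringify({
    msg_type: 13,
    timestamp: receivedMessage.timestamp
  }));
});
```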

**Timeout**:
- Signaling: ~60 seconds without heartbeat response
- Media: ~65 seconds without heartbeat response

**Failure to respond = connection closed!**
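
Heartbeats can also help the client notice a socket that went silent without a close event. A minimal sketch, assuming the server-side timeouts are a reasonable client-side threshold as well (that reuse is an assumption, not documented behavior); `createLivenessTracker` is a hypothetical helper.

```javascript
// Assumption: the server timeouts are reused as client-side thresholds
const SILENCE_LIMIT_MS = { signaling: 60000, media: 65000 };

// Hypothetical helper. `now` is injectable so the logic can be tested.
function createLivenessTracker(connectionType, now = Date.now) {
  const limitMs = SILENCE_LIMIT_MS[connectionType];
  let lastSeen = now();

  return {
    // Call on every inbound message, including keep-alive requests
    touch() {
      lastSeen = now();
    },
    // True once the socket has been silent for longer than the limit
    isStale() {
      return now() - lastSeen > limitMs;
    }
  };
}
```

Poll `isStale()` on an interval and close the socket when it returns `true`, so the normal reconnection path takes over.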

## Reconnection

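RTMS does **NOT** auto-reconnect. You must implement reconnection yourself:

```javascript
// Assumed initial delay; reset it after a successful handshake
let retryDelay = 1000;

ws.on('close', (code, reason) => {
  console.log(`Connection closed: ${code} ${reason}`);

  // reconnect() is your own function: open a new socket,
  // re-attach these listeners, and repeat the handshake
  setTimeout(() => {
    reconnect();
  }, retryDelay);

  // Exponential backoff: double the delay, capped at 30 seconds
  retryDelay = Math.min(retryDelay * 2, 30000);
});
```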

**Timeouts**:

| Connection | Reconnection Window |
|------------|---------------------|
| Signaling | 60 seconds |
| Media | 65 seconds |
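
These windows limit how many backoff attempts are worth making. A minimal sketch, assuming a 1-second initial delay and ignoring the time each attempt itself takes; `backoffSchedule` is a hypothetical helper.

```javascript
// Hypothetical helper: list the retry delays that fit inside a window.
// Assumption: 1 s initial delay; connection time is not counted.
function backoffSchedule(windowMs, initialMs = 1000, capMs = 30000) {
  const delays = [];
  let elapsed = 0;
  let delay = initialMs;

  // Stop once the next attempt would start after the window has closed
  while (elapsed + delay <= windowMs) {
    delays.push(delay);
    elapsed += delay;
    delay = Math.min(delay * 2, capMs);
  }
  return delays;
}

console.log(backoffSchedule(60000)); // [ 1000, 2000, 4000, 8000, 16000 ]
console.log(backoffSchedule(65000)); // [ 1000, 2000, 4000, 8000, 16000, 30000 ]
```

Under these assumptions the sixth attempt starts at 61 seconds: inside the media window, but too late for signaling. A lower cap fits more attempts into the window.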

## Server URL Geo-Routing

Server URLs contain region codes:

| Code | Location |
|------|----------|
| `sjc` | San Jose, California |
| `iad` | Washington DC |
| `sin` | Singapore |
| `fra` | Frankfurt, Germany |
| `syd` | Sydney, Australia |

**Example**: `wss://rtms-sjc1.zoom.us/...`

For production, route to workers in the same region as the Zoom server for lower latency.
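
A minimal sketch of that routing, assuming every hostname follows the `rtms-<code><number>` pattern of the example URL (only one hostname is shown, so the pattern is an assumption). The worker pool names and both functions are hypothetical.

```javascript
// Hypothetical worker pools, keyed by the region codes in the table
const WORKER_POOLS = {
  sjc: 'workers-us-west',
  iad: 'workers-us-east',
  sin: 'workers-singapore',
  fra: 'workers-frankfurt',
  syd: 'workers-sydney'
};

// Assumption: hostnames look like rtms-<3-letter code><digits>.<domain>
function regionFromServerUrl(serverUrl) {
  const match = new URL(serverUrl).hostname.match(/^rtms-([a-z]{3})\d*\./);
  return match ? match[1] : null;
}

// Fall back to a default pool for unknown codes or hostname formats
function pickWorkerPool(serverUrl, fallback = 'workers-default') {
  return WORKER_POOLS[regionFromServerUrl(serverUrl)] ?? fallback;
}

console.log(pickWorkerPool('wss://rtms-sjc1.zoom.us/')); // workers-us-west
```

The fallback keeps streams flowing if a region code appears that is not in the table.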

## Next Steps

- **[Lifecycle Flow](lifecycle-flow.md)** - Complete webhook-to-streaming sequence
- **[SDK Quickstart](../examples/sdk-quickstart.md)** - SDK handles all this for you
- **[Manual WebSocket](../examples/manual-websocket.md)** - Full protocol implementation
