# RTMS Lifecycle Flow

Complete flow from meeting/webinar/session start through media streaming and teardown.

## High-Level Flow

```
┌─────────────────────────────┐
│  Meeting/Webinar/Session    │
│  Starts                     │
└────────────┬────────────────┘
             │
             ▼
┌─────────────────────────────┐
│  Zoom sends webhook event   │
│  meeting.rtms_started  OR   │
│  webinar.rtms_started  OR   │
│  session.rtms_started       │
└────────┬────────────────────┘
         │
         ▼
┌──────────────────┐
│  Your server     │
│  receives        │
│  webhook         │
│                  │
│  RESPOND 200     │
│  IMMEDIATELY!    │
└────────┬─────────┘
         │
         ▼
┌──────────────────┐
│  Connect to      │
│  Signaling WS    │
│                  │
│  Send handshake  │
│  (msg_type: 1)   │
└────────┬─────────┘
         │
         ▼
┌──────────────────┐
│  Receive         │
│  handshake resp  │
│  (msg_type: 2)   │
│                  │
│  Extract media   │
│  server URL      │
└────────┬─────────┘
         │
         ▼
┌──────────────────┐
│  Connect to      │
│  Media WS        │
│                  │
│  Send handshake  │
│  (msg_type: 3)   │
└────────┬─────────┘
         │
         ▼
┌──────────────────┐
│  Receive media   │
│  handshake resp  │
│  (msg_type: 4)   │
└────────┬─────────┘
         │
         ▼
┌──────────────────┐
│  Send Client     │
│  Ready to        │
│  Signaling       │
│  (msg_type: 7)   │
└────────┬─────────┘
         │
         ▼
┌──────────────────┐
│  Receive media   │
│  data:           │
│  - Audio (14)    │
│  - Video (15)    │
│  - Share (16)    │
│  - Transcript(17)│
│  - Chat (18)     │
└────────┬─────────┘
         │
         ▼
┌──────────────────┐
│  Respond to      │
│  heartbeats      │
│  (12 -> 13)      │
└────────┬─────────┘
         │
         ▼
┌─────────────────────────────┐
│  Optional control-plane     │
│  actions during stream      │
│  - EVENT_SUBSCRIPTION       │
│  - VIDEO_SUBSCRIPTION_REQ   │
│  - STREAM_CLOSE_REQ         │
└────────────┬────────────────┘
             │
             ▼
┌─────────────────────────────┐
│  meeting/webinar/session    │
│  .rtms_stopped              │
│                             │
│  Close sockets              │
│  Cleanup                    │
└─────────────────────────────┘
```
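
The handshake portion of this diagram can be read as a small state machine. The sketch below is a minimal model of it: the `msg_type` values come from the diagram, while the state names, the action strings, and the `step` function are hypothetical and not part of any Zoom API.

```javascript
// Hypothetical model of the flow: returns the next state and what to do.
function step(state, socket, msg) {
  // Heartbeats are answered on the socket that asked, in any state
  if (msg.msg_type === 12) {
    return { state, action: `send 13 on ${socket}` };
  }

  if (state === 'SIGNALING_HANDSHAKE' && socket === 'signaling' && msg.msg_type === 2) {
    return msg.status_code === 0
      ? { state: 'MEDIA_HANDSHAKE', action: 'connect media, send 3' }
      : { state: 'FAILED', action: 'close sockets' };
  }

  if (state === 'MEDIA_HANDSHAKE' && socket === 'media' && msg.msg_type === 4) {
    // Client Ready (7) goes to the signaling socket, not the media socket
    return msg.status_code === 0
      ? { state: 'STREAMING', action: 'send 7 on signaling' }
      : { state: 'FAILED', action: 'close sockets' };
  }

  if (state === 'STREAMING' && socket === 'media' && msg.msg_type >= 14 && msg.msg_type <= 18) {
    return { state, action: 'process media' };
  }

  return { state, action: 'ignore' };
}

// Replay a successful startup, beginning after msg_type 1 was sent
let current = 'SIGNALING_HANDSHAKE';
const trace = [
  ['signaling', { msg_type: 2, status_code: 0 }],
  ['media', { msg_type: 4, status_code: 0 }],
  ['media', { msg_type: 14 }]
];
for (const [socket, msg] of trace) {
  const next = step(current, socket, msg);
  console.log(`${current} -> ${next.state}: ${next.action}`);
  current = next.state;
}
```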

## Detailed Steps

### Step 1: Receive Webhook

When RTMS starts, Zoom sends a webhook. The event name and payload differ by product:

**Meeting RTMS:**
```json
{
  "event": "meeting.rtms_started",
  "payload": {
    "account_id": "abc123",
    "object": {
      "meeting_id": "123456789",
      "meeting_uuid": "AbC123...",
      "host_id": "user123",
      "rtms_stream_id": "stream123==",
      "server_urls": "wss://rtms-sjc1.zoom.us/...",
      "signature": "pre_computed_signature"
    }
  }
}
```

**Webinar RTMS:**
```json
{
  "event": "webinar.rtms_started",
  "payload": {
    "account_id": "abc123",
    "object": {
      "meeting_id": "123456789",
      "meeting_uuid": "AbC123...",
      "host_id": "user123",
      "rtms_stream_id": "stream123==",
      "server_urls": "wss://rtms-sjc1.zoom.us/...",
      "signature": "pre_computed_signature"
    }
  }
}
```

> **Note**: Webinar payloads use `meeting_uuid`, NOT `webinar_uuid`.

**Video SDK RTMS:**
```json
{
  "event": "session.rtms_started",
  "payload": {
    "account_id": "abc123",
    "object": {
      "session_id": "SessionABC...",
      "rtms_stream_id": "stream123==",
      "server_urls": "wss://rtms-sjc1.zoom.us/...",
      "signature": "pre_computed_signature"
    }
  }
}
```

> **Note**: Video SDK payloads use `session_id` instead of `meeting_uuid`.

### Product Differences

| Aspect | Meetings | Webinars | Video SDK |
|--------|----------|----------|-----------|
| Webhook event | `meeting.rtms_started` | `webinar.rtms_started` | `session.rtms_started` |
| Payload ID field | `meeting_uuid` | `meeting_uuid` (same!) | `session_id` |
| App type | General App (OAuth) | General App (OAuth) | Video SDK App (SDK Key/Secret) |
| Participants | All participants | Panelists have full streams; attendees may not | All participants |
| Protocol after connect | Identical | Identical | Identical |
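
Because the protocol is identical after connecting, the product differences can be absorbed once, at the webhook boundary. A minimal sketch: `normalizeRTMSWebhook`, its output field names, and the `credentials` labels are hypothetical, and the fallback to a flat `payload` (no `object` wrapper) is a defensive assumption.

```javascript
// One entry per column of the table; `credentials` labels are hypothetical
const PRODUCTS = new Map([
  ['meeting', { idField: 'meeting_uuid', credentials: 'oauth' }],
  ['webinar', { idField: 'meeting_uuid', credentials: 'oauth' }],
  ['session', { idField: 'session_id', credentials: 'videoSdk' }]
]);

// Hypothetical helper: turn any RTMS webhook body into one common shape
function normalizeRTMSWebhook({ event, payload }) {
  const product = event.split('.')[0];  // e.g. "webinar.rtms_started" -> "webinar"
  const config = PRODUCTS.get(product);
  if (!config) throw new Error(`Unknown RTMS event: ${event}`);

  // Assumption: tolerate both nested and flat payloads
  const fields = payload.object ?? payload;
  return {
    product,
    credentials: config.credentials,
    idValue: fields[config.idField],
    streamId: fields.rtms_stream_id,
    serverUrl: fields.server_urls
  };
}

const webinar = normalizeRTMSWebhook({
  event: 'webinar.rtms_started',
  payload: { object: { meeting_uuid: 'uuid-1', rtms_stream_id: 'stream123==' } }
});
console.log(webinar.idValue);  // uuid-1
```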

**CRITICAL**: Respond with HTTP 200 **IMMEDIATELY** before any processing!

```javascript
const RTMS_EVENTS = ['meeting.rtms_started', 'webinar.rtms_started', 'session.rtms_started'];

app.post('/webhook', (req, res) => {
  res.status(200).send();  // FIRST!
  
  const { event, payload } = req.body;
  if (RTMS_EVENTS.includes(event)) {
    handleRTMSStarted(payload);
  }
});
```

**Why?** If your response is slow, Zoom retries the webhook. Handling the retry opens a second connection to the same stream, which disconnects the first one.
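
One way to keep the acknowledgement independent of the connection work is to defer that work and contain its errors, since they can no longer affect a response that has already been sent. This is a sketch assuming an Express-style `req`/`res`; `createWebhookHandler`, `onStarted`, and `defer` are hypothetical names.

```javascript
const START_EVENTS = new Set([
  'meeting.rtms_started',
  'webinar.rtms_started',
  'session.rtms_started'
]);

// Hypothetical factory; `defer` is injectable so ordering can be tested
function createWebhookHandler(onStarted, defer = setImmediate) {
  return (req, res) => {
    res.status(200).send();  // Acknowledge before doing anything else

    const { event, payload } = req.body ?? {};
    if (!START_EVENTS.has(event)) return;

    defer(async () => {
      try {
        // Assumption: fields may be nested under payload.object or flat
        await onStarted(payload.object ?? payload);
      } catch (error) {
        // The 200 is already sent, so log instead of throwing
        console.error('Failed to start RTMS:', error);
      }
    });
  };
}
```

Mount it with `app.post('/webhook', createWebhookHandler(handleRTMSStarted))`.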

### Step 2: Connect to Signaling WebSocket

```javascript
const signalingWs = new WebSocket(payload.server_urls);

// Use meeting_uuid for meetings/webinars, session_id for Video SDK
const idValue = payload.meeting_uuid || payload.session_id;

signalingWs.on('open', () => {
  const signature = generateSignature(
    CLIENT_ID, 
    idValue, 
    payload.rtms_stream_id, 
    CLIENT_SECRET
  );

  signalingWs.send(JSON.stringify({
    msg_type: 1,                    // Handshake request
    protocol_version: 1,
    meeting_uuid: idValue,
    rtms_stream_id: payload.rtms_stream_id,
    signature: signature,
    media_type: 9                   // Audio(1) + Transcript(8)
  }));
});
```
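
The snippet above calls `generateSignature` without defining it. A minimal sketch, assuming the signature is a hex-encoded HMAC-SHA256 of the comma-joined client ID, meeting UUID (or session ID), and stream ID, keyed with the client secret; this page does not specify the format, so confirm it against Zoom's RTMS documentation.

```javascript
const crypto = require('crypto');

// Assumption: message format is "clientId,idValue,streamId", output is hex
function generateSignature(clientId, idValue, streamId, clientSecret) {
  const message = `${clientId},${idValue},${streamId}`;
  return crypto
    .createHmac('sha256', clientSecret)
    .update(message)
    .digest('hex');
}

// Placeholder values for illustration only
const exampleSignature = generateSignature('my-client-id', 'uuid-1', 'stream123==', 'my-secret');
console.log(exampleSignature.length);  // 64
```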

### Step 3: Handle Signaling Response

```javascript
signalingWs.on('message', (data) => {
  const msg = JSON.parse(data);
  
  switch (msg.msg_type) {
    case 2:  // Handshake response
      if (msg.status_code === 0) {
        // Extract media server URL
        const mediaUrl = msg.media_server.server_urls.all;
        connectToMediaServer(mediaUrl);
      } else {
        console.error('Handshake failed:', msg.status_code);
      }
      break;
      
    case 12:  // Keep alive request
      signalingWs.send(JSON.stringify({
        msg_type: 13,
        timestamp: msg.timestamp
      }));
      break;
  }
});
```
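
Both sockets receive keep-alive requests and answer them the same way, so the reply can live in one helper. In this sketch `attachKeepAlive` is a hypothetical name and an `EventEmitter` stands in for a `ws` socket.

```javascript
const { EventEmitter } = require('events');

// Hypothetical helper: answer every keep-alive request (12) with a response (13)
function attachKeepAlive(ws) {
  ws.on('message', (data) => {
    const msg = JSON.parse(data.toString());
    if (msg.msg_type !== 12) return;
    // Echo the server's timestamp rather than generating a new one
    ws.send(JSON.stringify({ msg_type: 13, timestamp: msg.timestamp }));
  });
}

// Fake socket that records what would be sent
const fakeWs = new EventEmitter();
const sent = [];
fakeWs.send = (text) => sent.push(JSON.parse(text));

attachKeepAlive(fakeWs);
fakeWs.emit('message', Buffer.from('{"msg_type":12,"timestamp":1700000000000}'));
console.log(sent[0].msg_type);  // 13
```

If you attach this helper to a socket, drop that socket's `case 12` branch so each request gets exactly one reply.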

### Step 4: Connect to Media WebSocket

```javascript
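// Module-level: rtms_stream_id -> media socket
const mediaConnections = new Map();

// idValue, streamId (rtms_stream_id), and signature are the values
// used in the signaling handshake
function connectToMediaServer(mediaUrl) {
  const mediaWs = new WebSocket(mediaUrl);
  mediaConnections.set(streamId, mediaWs);
  // mediaWs is local, so register the Step 5 and Step 6 handlers in this function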
  
  mediaWs.on('open', () => {
    mediaWs.send(JSON.stringify({
      msg_type: 3,                  // Media handshake request
      protocol_version: 1,
      meeting_uuid: idValue,        // meeting_uuid or session_id
      rtms_stream_id: streamId,
      signature: signature,
      media_type: 9,                // Audio + Transcript
      payload_encryption: false,
      media_params: {
        audio: {
          content_type: 2,          // RAW_AUDIO
          sample_rate: 1,           // 16kHz
          channel: 1,               // Mono
          codec: 1,                 // L16 (PCM)
          data_opt: 1,              // Mixed stream
          send_rate: 20             // 20ms chunks
        },
        transcript: {
          content_type: 5,          // TEXT
          src_language: 9,          // English
          enable_lid: false         // Fixed language, no auto-switch
        }
      }
    }));
  });
}
```
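
The value `media_type: 9` is Audio (1) plus Transcript (8), which reads as a bit mask. The sketch below builds such a mask by name. Only the audio and transcript values appear on this page; the video, share, and chat values and the `mediaTypeFor` helper are assumptions to verify before use.

```javascript
const MEDIA_TYPE = {
  audio: 1,
  video: 2,       // Assumption
  share: 4,       // Assumption
  transcript: 8,
  chat: 16        // Assumption
};

// Hypothetical helper: OR the requested flags into one media_type value
function mediaTypeFor(...names) {
  return names.reduce((mask, name) => {
    const flag = MEDIA_TYPE[name];
    if (typeof flag !== 'number') throw new Error(`Unknown media type: ${name}`);
    return mask | flag;
  }, 0);
}

console.log(mediaTypeFor('audio', 'transcript'));  // 9
```

Bitwise OR is safer than addition here because listing the same type twice does not change the result.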

### Step 5: Start Streaming

After media handshake succeeds, tell signaling you're ready:

```javascript
mediaWs.on('message', (data) => {
  const msg = JSON.parse(data);
  
  if (msg.msg_type === 4 && msg.status_code === 0) {
    // Media handshake success - tell signaling we're ready
    signalingWs.send(JSON.stringify({
      msg_type: 7,                  // Client ready
      rtms_stream_id: streamId
    }));
  }
});
```
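
Steps 5 and 6 each register a `message` listener on the media socket, so every frame is parsed twice. As an alternative, a lookup table keyed by `msg_type` parses once and skips malformed frames. `createDispatcher` and the handler bodies are hypothetical.

```javascript
// Hypothetical dispatcher: returns true if a handler ran for the frame
function createDispatcher(handlers) {
  return (data) => {
    let msg;
    try {
      msg = JSON.parse(data.toString());
    } catch {
      return false;  // Ignore frames that are not valid JSON
    }
    const handler = handlers[msg?.msg_type];
    if (!handler) return false;
    handler(msg);
    return true;
  };
}

// Stand-in for messages sent on the signaling socket
const signalingOutbox = [];

const onMediaMessage = createDispatcher({
  4: (msg) => {
    if (msg.status_code === 0) {
      signalingOutbox.push({ msg_type: 7, rtms_stream_id: 'stream123==' });
    }
  },
  17: (msg) => console.log(`${msg.user_name}: ${msg.content}`)
});

onMediaMessage('{"msg_type":4,"status_code":0}');
```

Register it once with `mediaWs.on('message', onMediaMessage)`.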

### Step 6: Receive Media Data

```javascript
mediaWs.on('message', (data) => {
  const msg = JSON.parse(data);
  
  switch (msg.msg_type) {
    case 14: {  // Audio
      const audioBuffer = Buffer.from(msg.content, 'base64');
      processAudio(audioBuffer, msg.user_name, msg.timestamp);
      break;
    }
      
    case 15: {  // Video
      const videoBuffer = Buffer.from(msg.content, 'base64');
      processVideo(videoBuffer, msg.user_name, msg.timestamp);
      break;
    }
      
    case 16: {  // Screen share
      const shareBuffer = Buffer.from(msg.content, 'base64');
      processScreenShare(shareBuffer, msg.user_name, msg.timestamp);
      break;
    }
      
    case 17:  // Transcript
      console.log(`${msg.user_name}: ${msg.content}`);
      break;
      
    case 18:  // Chat
      console.log(`[Chat] ${msg.user_name}: ${msg.content}`);
      break;
      
    case 12:  // Keep alive
      mediaWs.send(JSON.stringify({
        msg_type: 13,
        timestamp: msg.timestamp
      }));
      break;
  }
});
```
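
With the audio parameters from Step 4 (16 kHz, mono, L16, 20 ms), each chunk should hold 16000 × 0.020 = 320 samples, or 640 bytes at 2 bytes per sample, which makes a useful sanity check. The sketch below decodes a chunk; `decodeL16` is a hypothetical helper and little-endian byte order is an assumption.

```javascript
const SAMPLE_RATE_HZ = 16000;
const CHANNELS = 1;
const BYTES_PER_SAMPLE = 2;  // L16 = 16-bit PCM

// Hypothetical helper: base64 audio -> signed samples plus duration
function decodeL16(base64) {
  const bytes = Buffer.from(base64, 'base64');
  const count = Math.floor(bytes.length / BYTES_PER_SAMPLE);
  const samples = new Int16Array(count);
  for (let i = 0; i < count; i++) {
    // Assumption: little-endian samples
    samples[i] = bytes.readInt16LE(i * BYTES_PER_SAMPLE);
  }
  const durationMs = (count * 1000) / (SAMPLE_RATE_HZ * CHANNELS);
  return { samples, durationMs };
}

// A silent 640-byte chunk
const chunk = decodeL16(Buffer.alloc(640).toString('base64'));
console.log(chunk.samples.length, chunk.durationMs);  // 320 20
```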

### Step 6A: Track Available Participant Video Streams

In single-individual-video mode, the signaling socket tells you whose camera is currently available. Call `handleEventUpdate` from your signaling message handler when an event update arrives.

```javascript
const activeVideoUsers = new Set();

function handleEventUpdate(msg) {
  const eventType = msg.event?.event_type;
  const participants = msg.event?.participants || [];

  if (eventType === 8) { // PARTICIPANT_VIDEO_ON
    for (const participant of participants) activeVideoUsers.add(participant.user_id);
  }

  if (eventType === 9) { // PARTICIPANT_VIDEO_OFF
    for (const participant of participants) activeVideoUsers.delete(participant.user_id);
  }
}
```

Use these events to determine which participant video streams you can currently subscribe to.
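
A single global `Set` mixes participants together when one server handles several streams. A sketch that keeps one set per stream, using the same event types; `videoUsersByStream` and `trackVideoEvent` are hypothetical names.

```javascript
const PARTICIPANT_VIDEO_ON = 8;
const PARTICIPANT_VIDEO_OFF = 9;

// Hypothetical store: rtms_stream_id -> Set of user_id with camera on
const videoUsersByStream = new Map();

function trackVideoEvent(streamId, msg) {
  const eventType = msg.event?.event_type;
  if (eventType !== PARTICIPANT_VIDEO_ON && eventType !== PARTICIPANT_VIDEO_OFF) return;

  if (!videoUsersByStream.has(streamId)) videoUsersByStream.set(streamId, new Set());
  const users = videoUsersByStream.get(streamId);

  for (const { user_id } of msg.event.participants ?? []) {
    if (eventType === PARTICIPANT_VIDEO_ON) users.add(user_id);
    else users.delete(user_id);
  }
}

trackVideoEvent('streamA', { event: { event_type: 8, participants: [{ user_id: 1 }, { user_id: 2 }] } });
trackVideoEvent('streamB', { event: { event_type: 8, participants: [{ user_id: 1 }] } });
trackVideoEvent('streamA', { event: { event_type: 9, participants: [{ user_id: 1 }] } });
```

Delete the stream's entry when the stream stops so the map does not grow without bound.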

### Step 6B: Select One Participant Video Stream

```javascript
function subscribeToParticipantVideo(streamId, userId) {
  const signalingWs = signalingConnections.get(streamId);
  if (!signalingWs) return;

  signalingWs.send(JSON.stringify({
    msg_type: 28, // VIDEO_SUBSCRIPTION_REQ
    user_id: userId,
    subscribe: true,
    timestamp: Date.now()
  }));
}
```

Important constraints:

- Only one participant stream can be active at a time.
- The newest successful subscription replaces the previous selection.
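
These constraints mean the client only needs to remember one selected user. The sketch below adds an illustrative fallback policy: when the selected camera turns off, it subscribes to another available one. `createVideoSelector` is hypothetical, and it assumes each request succeeds; production code should confirm the subscription before updating its selection.

```javascript
// Hypothetical selector; `send` delivers an object on the signaling socket
function createVideoSelector(send) {
  const available = new Set();
  let selected = null;

  function select(userId) {
    if (!available.has(userId) || userId === selected) return false;
    send({ msg_type: 28, user_id: userId, subscribe: true, timestamp: Date.now() });
    selected = userId;  // Assumption: the request succeeds and replaces the old one
    return true;
  }

  return {
    select,
    current: () => selected,
    videoOn(userId) {
      available.add(userId);
      if (selected === null) select(userId);
    },
    videoOff(userId) {
      available.delete(userId);
      if (selected !== userId) return;
      selected = null;
      const [next] = available;  // Earliest camera still on, if any
      if (next !== undefined) select(next);
    }
  };
}

const requests = [];
const selector = createVideoSelector((msg) => requests.push(msg));
selector.videoOn(101);   // Nothing selected yet, so 101 is subscribed
selector.videoOn(102);   // 101 stays selected
selector.videoOff(101);  // Falls back to 102
```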

### Step 7: Handle Session End

```javascript
const RTMS_STOP_EVENTS = ['meeting.rtms_stopped', 'webinar.rtms_stopped', 'session.rtms_stopped'];

// Via webhook
app.post('/webhook', (req, res) => {
  res.status(200).send();
  
  const { event, payload } = req.body;
  
  if (RTMS_STOP_EVENTS.includes(event)) {
    const streamId = payload.rtms_stream_id;
    
    // Close connections
    signalingConnections.get(streamId)?.close();
    mediaConnections.get(streamId)?.close();
    
    // Cleanup
    signalingConnections.delete(streamId);
    mediaConnections.delete(streamId);
  }
});

// Also handle WebSocket close events
signalingWs.on('close', (code, reason) => {
  console.log('Signaling closed:', code, reason);
  // Implement reconnection if needed
});
```
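
A `close` event also fires during normal shutdown, so reconnection should happen only while the stream is still tracked as active. One possible approach is capped exponential backoff. All names and limits below are hypothetical, and how long RTMS accepts a reconnect is not covered on this page.

```javascript
// Hypothetical helper: create one reconnector per stream
function createReconnector({
  isActive,               // (streamId) => boolean
  connect,                // (streamId) => void
  schedule = setTimeout,
  maxAttempts = 5,        // Assumption: illustrative limit
  baseMs = 1000           // Assumption: illustrative first delay
}) {
  let attempts = 0;

  return {
    // Call after a successful handshake to reset the backoff
    onConnected() {
      attempts = 0;
    },
    // Call from the socket's close handler; returns true if a retry is queued
    onClose(streamId) {
      if (!isActive(streamId) || attempts >= maxAttempts) return false;
      const delayMs = baseMs * 2 ** attempts;  // Doubles on each attempt
      attempts += 1;
      schedule(() => {
        // The stop webhook may have arrived while waiting
        if (isActive(streamId)) connect(streamId);
      }, delayMs);
      return true;
    }
  };
}
```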

### Optional: Client-Initiated Graceful Close

Your backend can ask RTMS to terminate the stream cleanly by sending `STREAM_CLOSE_REQ` on the signaling socket:

```javascript
function closeStream(streamId) {
  const signalingWs = signalingConnections.get(streamId);
  if (!signalingWs) return;

  signalingWs.send(JSON.stringify({
    msg_type: 21, // STREAM_CLOSE_REQ
    rtms_stream_id: streamId
  }));
}
```

Expect a `STREAM_CLOSE_RESP` followed by normal socket teardown.
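
To avoid waiting forever if that response never arrives, the request can be paired with a timeout. The `msg_type` of `STREAM_CLOSE_RESP` is 22. In this sketch the 5-second timeout is an example value, and `closeGracefully` is a hypothetical helper for a `ws`-style socket.

```javascript
const STREAM_CLOSE_REQ = 21;
const STREAM_CLOSE_RESP = 22;

// Hypothetical helper: onDone receives 'acknowledged' or 'timeout'
function closeGracefully(ws, streamId, onDone, timeoutMs = 5000) {
  const finish = (outcome) => {
    clearTimeout(timer);
    ws.off('message', onMessage);  // With the timer cleared, finish runs only once
    ws.close();
    onDone(outcome);
  };

  const onMessage = (data) => {
    const msg = JSON.parse(data.toString());
    if (msg.msg_type === STREAM_CLOSE_RESP) finish('acknowledged');
  };

  const timer = setTimeout(() => finish('timeout'), timeoutMs);
  ws.on('message', onMessage);
  ws.send(JSON.stringify({ msg_type: STREAM_CLOSE_REQ, rtms_stream_id: streamId }));
}
```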

## Session Tracking

**CRITICAL**: Track active sessions to prevent duplicate connections!

```javascript
const activeSessions = new Map();

// `payload` holds the RTMS fields (payload.object in the Step 1 examples)
function handleRTMSStarted(payload) {
  const streamId = payload.rtms_stream_id;
  
  // Check for existing connection
  if (activeSessions.has(streamId)) {
    console.log('Already connected to this stream, ignoring');
    return;
  }
  
  // Mark as active (meeting_uuid for meetings/webinars, session_id for Video SDK)
  activeSessions.set(streamId, {
    startTime: Date.now(),
    idValue: payload.meeting_uuid || payload.session_id
  });
  
  // Connect
  connectToRTMS(payload);
}

function handleRTMSStopped(payload) {
  const streamId = payload.rtms_stream_id;
  activeSessions.delete(streamId);
  // ... cleanup
}
```
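
Keeping the duplicate check and the sockets in one record makes cleanup a single call and covers a socket that finishes opening after the stream has already stopped. `SessionRegistry` and its methods are hypothetical, and the sketch assumes a single Node.js process; multiple instances would need a shared store.

```javascript
// Hypothetical in-memory registry (assumption: one process handles all webhooks)
class SessionRegistry {
  #sessions = new Map();

  // Returns false for a duplicate webhook
  claim(streamId, idValue) {
    if (this.#sessions.has(streamId)) return false;
    this.#sessions.set(streamId, { idValue, startTime: Date.now(), sockets: [] });
    return true;
  }

  // Closes the socket right away if the stream is no longer tracked
  addSocket(streamId, ws) {
    const session = this.#sessions.get(streamId);
    if (!session) {
      ws.close();
      return false;
    }
    session.sockets.push(ws);
    return true;
  }

  release(streamId) {
    const session = this.#sessions.get(streamId);
    if (!session) return;
    // Delete first so close handlers see the stream as inactive
    this.#sessions.delete(streamId);
    for (const ws of session.sockets) ws.close();
  }

  has(streamId) {
    return this.#sessions.has(streamId);
  }
}

const registry = new SessionRegistry();
console.log(registry.claim('stream123==', 'uuid-1'));  // true
console.log(registry.claim('stream123==', 'uuid-1'));  // false
```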

## Error Handling

```javascript
// SDK state management (from Arlo sample)
try {
  client.join(payload);
} catch (error) {
  if (error.message?.includes('Invalid status')) {
    console.warn('SDK in invalid state, waiting to retry...');
    
    setTimeout(() => {
      handleRTMSStarted(payload);
    }, 2000);
  }
}
```
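
The retry above has no upper bound on attempts. A sketch of a bounded variant, assuming `client.join` throws synchronously as it does in the snippet; `joinWithRetry`, its options, and the three-attempt limit are hypothetical.

```javascript
// Hypothetical wrapper around client.join
function joinWithRetry(client, payload, {
  maxAttempts = 3,          // Assumption: illustrative limit
  delayMs = 2000,
  schedule = setTimeout,
  onFailure = console.error
} = {}) {
  let attempt = 0;

  const tryJoin = () => {
    attempt += 1;
    try {
      client.join(payload);
    } catch (error) {
      // Only the "Invalid status" error is treated as transient
      const retryable = error.message?.includes('Invalid status');
      if (retryable && attempt < maxAttempts) {
        schedule(tryJoin, delayMs);
      } else {
        onFailure(error);
      }
    }
  };

  tryJoin();
}
```

Retrying `join` directly keeps the `activeSessions` entry in place while waiting, so duplicate webhooks are still ignored; use `onFailure` to remove the entry once the attempts run out.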

## Next Steps

- **[SDK Quickstart](../examples/sdk-quickstart.md)** - SDK handles all this automatically
- **[Manual WebSocket](../examples/manual-websocket.md)** - Full implementation code
- **[Common Issues](../troubleshooting/common-issues.md)** - Debugging connection problems
