# AI Integration Patterns

Patterns for connecting RTMS to AI services that handle transcription, analysis, and meeting assistance. These examples work with meetings, webinars, and Video SDK sessions.

## Audio Transcription with External Services

### Deepgram Integration

```javascript
import rtms from "@zoom/rtms";
import { createClient } from "@deepgram/sdk";

const RTMS_EVENTS = ["meeting.rtms_started", "webinar.rtms_started", "session.rtms_started"];
const deepgram = createClient(process.env.DEEPGRAM_API_KEY);

rtms.onWebhookEvent(({ event, payload }) => {
  if (!RTMS_EVENTS.includes(event)) return;

  const client = new rtms.Client();
  
  // Configure for Deepgram-compatible audio
  client.setAudioParams({
    codec: 1,          // L16 (PCM)
    sampleRate: 1,     // 16kHz
    channel: 1,        // Mono
    dataOpt: 1         // Mixed stream
  });

  // Create live transcription connection
  const connection = deepgram.listen.live({
    model: "nova-2",
    language: "en",
    smart_format: true,
    punctuate: true,
  });

  connection.on("Results", (data) => {
    const transcript = data.channel.alternatives[0].transcript;
    if (transcript) {
      console.log(`[Deepgram]: ${transcript}`);
    }
  });

  client.onAudioData((buffer, timestamp, metadata) => {
    // Send audio to Deepgram
    connection.send(buffer);
  });

  client.onLeave(() => {
    connection.finish();
  });

  client.join(payload);
});
```
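
Audio can start arriving before the provider's socket has finished opening, and not every SDK version queues it for you. A minimal sketch of a queue that holds chunks until the socket is ready follows; `createAudioGate` and `maxQueued` are hypothetical names, and the default cap assumes 20ms chunks.

```javascript
// Hypothetical helper: holds audio chunks until the provider socket is open.
// Assumption: 20ms chunks, so 250 queued chunks is about 5 seconds of audio.
function createAudioGate(send, maxQueued = 250) {
  let isOpen = false;
  const queue = [];

  return {
    push(chunk) {
      if (isOpen) {
        send(chunk);
        return;
      }
      queue.push(chunk);
      // Drop the oldest chunk so memory stays bounded if the socket never opens
      if (queue.length > maxQueued) queue.shift();
    },
    open() {
      isOpen = true;
      // Flush queued chunks in arrival order
      while (queue.length > 0) send(queue.shift());
    },
  };
}
```

Create it with `createAudioGate((chunk) => connection.send(chunk))`, call `push(buffer)` from `onAudioData`, and call `open()` from the connection's open event.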

### AssemblyAI Integration

```javascript
import rtms from "@zoom/rtms";
import { AssemblyAI } from "assemblyai";

const RTMS_EVENTS = ["meeting.rtms_started", "webinar.rtms_started", "session.rtms_started"];
const aai = new AssemblyAI({ apiKey: process.env.ASSEMBLYAI_API_KEY });

rtms.onWebhookEvent(({ event, payload }) => {
  if (!RTMS_EVENTS.includes(event)) return;

  const client = new rtms.Client();
  
  client.setAudioParams({
    codec: 1,          // L16 (PCM)
    sampleRate: 1,     // 16kHz
    channel: 1         // Mono
  });

  const transcriber = aai.realtime.createService({
    sampleRate: 16000,
  });

  transcriber.connect();

  transcriber.on("transcript", (transcript) => {
    if (transcript.text) {
      console.log(`[AssemblyAI]: ${transcript.text}`);
    }
  });

  client.onAudioData((buffer, timestamp, metadata) => {
    transcriber.sendAudio(buffer);
  });

  client.onLeave(() => {
    transcriber.close();
  });

  client.join(payload);
});
```
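
Some streaming APIs enforce a minimum chunk duration that is longer than a single RTMS audio frame, so check the provider's limits. The sketch below regroups 16kHz, 16-bit mono PCM into fixed-length chunks; `createRechunker` is a hypothetical helper and the 100ms target in the usage note is only an example value.

```javascript
// Assumption: 16kHz, 16-bit (2 bytes per sample), mono audio
const BYTES_PER_MS = 16000 * 2 / 1000; // 32 bytes

// Hypothetical helper: emits audio in chunks of exactly targetMs
function createRechunker(targetMs, emit) {
  const targetBytes = targetMs * BYTES_PER_MS;
  let pending = Buffer.alloc(0);

  return {
    write(buffer) {
      pending = Buffer.concat([pending, buffer]);
      while (pending.length >= targetBytes) {
        emit(pending.subarray(0, targetBytes));
        pending = pending.subarray(targetBytes);
      }
    },
    flush() {
      // Emit whatever is left, which may be shorter than targetMs
      if (pending.length > 0) emit(pending);
      pending = Buffer.alloc(0);
    },
  };
}
```

With `createRechunker(100, (chunk) => transcriber.sendAudio(chunk))`, five 20ms frames of 640 bytes become one 3200-byte chunk.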

### Whisper (Local) Integration

```javascript
import rtms from "@zoom/rtms";
import { Whisper } from "whisper-node";

const RTMS_EVENTS = ["meeting.rtms_started", "webinar.rtms_started", "session.rtms_started"];
const whisper = new Whisper("base.en");

let audioBuffer = Buffer.alloc(0);
const BUFFER_SIZE = 16000 * 10; // 10 seconds at 16kHz

rtms.onWebhookEvent(({ event, payload }) => {
  if (!RTMS_EVENTS.includes(event)) return;

  const client = new rtms.Client();
  
  client.setAudioParams({
    codec: 1,          // L16 (PCM)
    sampleRate: 1,     // 16kHz
    channel: 1         // Mono
  });

  client.onAudioData(async (buffer, timestamp, metadata) => {
    // Accumulate audio
    audioBuffer = Buffer.concat([audioBuffer, buffer]);
    
    // Transcribe when buffer is full
    if (audioBuffer.length >= BUFFER_SIZE) {
      const transcript = await whisper.transcribe(audioBuffer);
      console.log(`[Whisper]: ${transcript}`);
      audioBuffer = Buffer.alloc(0);
    }
  });

  client.join(payload);
});
```
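
Local Whisper bindings often expect a WAV file rather than raw PCM, so confirm the input format for the package version you install. A minimal sketch that prepends a standard 44-byte WAV header is below; `pcmToWav` is a hypothetical helper, and it assumes the samples are 16-bit little-endian.

```javascript
// Hypothetical helper: wraps raw PCM in a canonical 44-byte WAV header.
// Assumption: samples are signed 16-bit little-endian.
function pcmToWav(pcm, sampleRate = 16000, channels = 1) {
  const bitsPerSample = 16;
  const blockAlign = channels * bitsPerSample / 8;
  const header = Buffer.alloc(44);

  header.write("RIFF", 0);
  header.writeUInt32LE(36 + pcm.length, 4);          // File size minus 8 bytes
  header.write("WAVE", 8);
  header.write("fmt ", 12);
  header.writeUInt32LE(16, 16);                      // fmt chunk size
  header.writeUInt16LE(1, 20);                       // Format 1 = PCM
  header.writeUInt16LE(channels, 22);
  header.writeUInt32LE(sampleRate, 24);
  header.writeUInt32LE(sampleRate * blockAlign, 28); // Byte rate
  header.writeUInt16LE(blockAlign, 32);
  header.writeUInt16LE(bitsPerSample, 34);
  header.write("data", 36);
  header.writeUInt32LE(pcm.length, 40);              // Audio data size

  return Buffer.concat([header, pcm]);
}
```

Write the result to a temporary `.wav` file and pass that path to the transcriber if it does not accept buffers.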

## Meeting Summarization

### OpenAI/GPT Integration

```javascript
import rtms from "@zoom/rtms";
import OpenAI from "openai";

const RTMS_EVENTS = ["meeting.rtms_started", "webinar.rtms_started", "session.rtms_started"];
const openai = new OpenAI({ apiKey: process.env.OPENAI_API_KEY });

rtms.onWebhookEvent(({ event, payload }) => {
  if (!RTMS_EVENTS.includes(event)) return;

  const client = new rtms.Client();

  // Keep state per stream so concurrent meetings do not share transcripts or timers
  const transcripts = [];
  let summaryInterval;

  client.onTranscriptData((buffer, timestamp, metadata) => {
    const text = buffer.toString('utf8');
    transcripts.push({
      speaker: metadata.userName,
      text: text,
      time: new Date(timestamp)
    });
  });

  // Generate summary every 5 minutes
  summaryInterval = setInterval(async () => {
    if (transcripts.length === 0) return;

    const fullTranscript = transcripts
      .map(t => `${t.speaker}: ${t.text}`)
      .join('\n');

    const summary = await openai.chat.completions.create({
      model: "gpt-4",
      messages: [
        {
          role: "system",
          content: "Summarize this meeting transcript. Include key points, decisions, and action items."
        },
        {
          role: "user",
          content: fullTranscript
        }
      ]
    });

    console.log("Meeting Summary:", summary.choices[0].message.content);
  }, 5 * 60 * 1000);

  client.onLeave(async () => {
    clearInterval(summaryInterval);
    if (transcripts.length === 0) return; // Nothing to summarize
    
    // Generate final summary
    const fullTranscript = transcripts
      .map(t => `${t.speaker}: ${t.text}`)
      .join('\n');

    const summary = await openai.chat.completions.create({
      model: "gpt-4",
      messages: [
        {
          role: "system",
          content: `Create a comprehensive meeting summary with:
- Key topics discussed
- Decisions made
- Action items with owners
- Follow-up items`
        },
        {
          role: "user",
          content: fullTranscript
        }
      ]
    });

    console.log("Final Summary:", summary.choices[0].message.content);
  });

  client.join(payload);
});
```
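
The periodic summary resends the whole transcript every 5 minutes, so each request grows with the meeting. One alternative is a rolling summary that sends only the previous summary plus new segments. In this sketch, `createRollingSummarizer` and its `summarize` callback (any async function from prompt text to summary text) are hypothetical.

```javascript
// Hypothetical helper: `summarize` is assumed to be async (promptText) => summaryText
function createRollingSummarizer(summarize) {
  let summary = "";
  let cursor = 0; // Index of the first segment not yet summarized

  return async function update(transcripts) {
    const end = transcripts.length;
    if (end === cursor) return summary; // No new segments, skip the request

    const newText = transcripts
      .slice(cursor, end)
      .map(t => `${t.speaker}: ${t.text}`)
      .join('\n');

    const prompt = summary
      ? `Summary so far:\n${summary}\n\nNew transcript:\n${newText}`
      : newText;

    summary = await summarize(prompt);
    cursor = end; // Advance only on success so a failed call is retried next time
    return summary;
  };
}
```

Requests stay small, but detail lost in an early summary cannot be recovered later, so the final summary may still be worth running on the full transcript when it fits.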

## Real-Time Sentiment Analysis

```javascript
import rtms from "@zoom/rtms";

async function analyzeSentiment(text) {
  // Use any sentiment API (OpenAI, HuggingFace, etc.)
  const response = await fetch('https://api.openai.com/v1/chat/completions', {
    method: 'POST',
    headers: {
      'Authorization': `Bearer ${process.env.OPENAI_API_KEY}`,
      'Content-Type': 'application/json'
    },
    body: JSON.stringify({
      model: 'gpt-3.5-turbo',
      messages: [{
        role: 'user',
        content: `Analyze sentiment (positive/neutral/negative): "${text}"`
      }]
    })
  });
  
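  // Error responses have no `choices` field
  if (!response.ok) {
    throw new Error(`Sentiment request failed: ${response.status}`);
  }

  const data = await response.json();
  return data.choices[0].message.content;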
}

const RTMS_EVENTS = ["meeting.rtms_started", "webinar.rtms_started", "session.rtms_started"];

rtms.onWebhookEvent(({ event, payload }) => {
  if (!RTMS_EVENTS.includes(event)) return;

  const client = new rtms.Client();
  let recentTranscripts = [];

  client.onTranscriptData(async (buffer, timestamp, metadata) => {
    const text = buffer.toString('utf8');
    recentTranscripts.push(text);

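    // Analyze every 10 segments
    if (recentTranscripts.length >= 10) {
      const combinedText = recentTranscripts.join(' ');
      // Reset before awaiting so new segments are neither dropped nor analyzed twice
      recentTranscripts = [];

      try {
        const sentiment = await analyzeSentiment(combinedText);
        console.log(`Sentiment: ${sentiment}`);
      } catch (err) {
        console.error("Sentiment analysis failed:", err);
      }
    }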
  });

  client.join(payload);
});
```
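
The model replies in free text, which is awkward to chart or aggregate. A minimal sketch that reduces the reply to one of the three labels from the prompt is below; `parseSentimentLabel` and the `"unknown"` fallback are assumptions made for illustration.

```javascript
// Hypothetical helper: maps a free-text reply to a single label
function parseSentimentLabel(reply) {
  const matches = reply.toLowerCase().match(/\b(positive|neutral|negative)\b/g) ?? [];
  const distinct = new Set(matches);

  // Accept the reply only when it names exactly one label
  return distinct.size === 1 ? matches[0] : "unknown";
}
```

Keyword matching misreads negations such as "not positive", so asking the model to answer with a single word makes the result more reliable.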

## Audio Recording with Gap Filling

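Writing only the chunks that arrive skips any stretch with no audio, so the recording ends up shorter than the meeting. For continuous playback, fill those gaps with silence: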

```javascript
import rtms from "@zoom/rtms";
import fs from 'fs';

const RTMS_EVENTS = ["meeting.rtms_started", "webinar.rtms_started", "session.rtms_started"];
const SAMPLE_RATE = 16000;
const BYTES_PER_SAMPLE = 2; // 16-bit
const MS_PER_FRAME = 20;
const BYTES_PER_FRAME = SAMPLE_RATE * BYTES_PER_SAMPLE * MS_PER_FRAME / 1000;

function generateSilentFrame(durationMs) {
  const samples = SAMPLE_RATE * durationMs / 1000;
  return Buffer.alloc(samples * BYTES_PER_SAMPLE);
}

rtms.onWebhookEvent(({ event, payload }) => {
  if (!RTMS_EVENTS.includes(event)) return;

  const client = new rtms.Client();
  const streamId = payload.rtms_stream_id;
  
  fs.mkdirSync('recordings', { recursive: true }); // createWriteStream does not create directories
  const audioStream = fs.createWriteStream(`recordings/${streamId}.pcm`);
  let lastTimestamp = null;

  client.setAudioParams({
    codec: 1,          // L16 (PCM)
    sampleRate: 1,     // 16kHz
    channel: 1,        // Mono
    dataOpt: 1,        // Mixed stream
    duration: 20       // 20ms chunks
  });

  client.onAudioData((buffer, timestamp, metadata) => {
    if (lastTimestamp !== null) {
      const gap = timestamp - lastTimestamp;
      
      // Fill gaps >= 500ms with silence
      if (gap >= 500) {
        const silentFrames = Math.floor(gap / MS_PER_FRAME);
        console.log(`Gap detected: ${gap}ms, filling ${silentFrames} frames`);
        
        for (let i = 0; i < silentFrames; i++) {
          audioStream.write(generateSilentFrame(MS_PER_FRAME));
        }
      }
    }
    
    lastTimestamp = timestamp;
    audioStream.write(buffer);
  });

  client.onLeave(() => {
    audioStream.end();
    console.log(`Recording saved: recordings/${streamId}.pcm`);
  });

  client.join(payload);
});
```
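
The gap arithmetic is easier to check as a standalone function. Timestamps are in milliseconds, as in the example above; `silenceBytesForGap` is a hypothetical name.

```javascript
const MS_PER_FRAME = 20;
const BYTES_PER_FRAME = 16000 * 2 * MS_PER_FRAME / 1000; // 640 bytes at 16kHz, 16-bit mono

// Hypothetical helper: bytes of silence to insert between two chunks.
function silenceBytesForGap(lastTimestamp, timestamp, thresholdMs = 500) {
  const gap = timestamp - lastTimestamp;
  if (gap < thresholdMs) return 0;

  const missingFrames = Math.floor(gap / MS_PER_FRAME);
  return missingFrames * BYTES_PER_FRAME;
}

console.log(silenceBytesForGap(1000, 1600)); // 19200 (30 frames of 640 bytes)
```

A single `audioStream.write(Buffer.alloc(bytes))` can then replace the per-frame loop.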

## Multi-Format Transcript Output

Generate VTT, SRT, and TXT simultaneously:

```javascript
import rtms from "@zoom/rtms";
import fs from 'fs';

const RTMS_EVENTS = ["meeting.rtms_started", "webinar.rtms_started", "session.rtms_started"];

function formatVttTimestamp(ms) {
  const s = Math.floor(ms / 1000);
  const m = Math.floor(s / 60);
  const h = Math.floor(m / 60);
  const msec = ms % 1000;
  return `${String(h).padStart(2, '0')}:${String(m % 60).padStart(2, '0')}:${String(s % 60).padStart(2, '0')}.${String(msec).padStart(3, '0')}`;
}

function formatSrtTimestamp(ms) {
  return formatVttTimestamp(ms).replace('.', ',');
}

rtms.onWebhookEvent(({ event, payload }) => {
  if (!RTMS_EVENTS.includes(event)) return;

  const client = new rtms.Client();
  const streamId = payload.rtms_stream_id;
  
  const baseDir = `recordings/${streamId}`;
  fs.mkdirSync(baseDir, { recursive: true });
  
  fs.writeFileSync(`${baseDir}/transcript.vtt`, 'WEBVTT\n\n');
  let srtIndex = 1;
  let startTimestamp = null;

  client.onTranscriptData((buffer, timestamp, metadata) => {
    const text = buffer.toString('utf8');
    const userName = metadata.userName;
    
    if (startTimestamp === null) {
      startTimestamp = timestamp;
    }
    
    const relative = timestamp - startTimestamp; // Offset from the first segment, in ms
    const endTime = relative + 2000; // Fixed 2-second cue duration
    
    // VTT format
    const vttLine = `${formatVttTimestamp(relative)} --> ${formatVttTimestamp(endTime)}\n${userName}: ${text}\n\n`;
    fs.appendFileSync(`${baseDir}/transcript.vtt`, vttLine);
    
    // SRT format
    const srtLine = `${srtIndex++}\n${formatSrtTimestamp(relative)} --> ${formatSrtTimestamp(endTime)}\n${userName}: ${text}\n\n`;
    fs.appendFileSync(`${baseDir}/transcript.srt`, srtLine);
    
    // Plain text
    const txtLine = `[${new Date(timestamp).toISOString()}] ${userName}: ${text}\n`;
    fs.appendFileSync(`${baseDir}/transcript.txt`, txtLine);
  });

  client.join(payload);
});
```
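
A fixed 2-second duration makes cues overlap when segments arrive less than 2 seconds apart. One option is to hold each cue until the next segment arrives and end it there. In this sketch, `createCueTimer` and the 5-second cap are assumptions.

```javascript
// Hypothetical helper: emits { start, end, text } once a cue's end time is known.
// Assumption: a cue should stay on screen for at most 5 seconds.
function createCueTimer(emit, maxDurationMs = 5000) {
  let pending = null;

  function close(nextStart) {
    if (!pending) return;
    const capped = Math.min(nextStart, pending.start + maxDurationMs);
    // Keep end strictly after start, even for identical timestamps
    const end = Math.max(capped, pending.start + 1);
    emit({ ...pending, end });
    pending = null;
  }

  return {
    add(start, text) {
      close(start);
      pending = { start, text };
    },
    flush() {
      close(Infinity); // The last cue gets the maximum duration
    },
  };
}
```

Call `add(relative, text)` from `onTranscriptData` and `flush()` from `onLeave`; each cue is written one segment late.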

## Environment Variables

```bash
# Zoom RTMS
ZM_RTMS_CLIENT=your_client_id
ZM_RTMS_SECRET=your_client_secret

# AI Services
OPENAI_API_KEY=sk-...
DEEPGRAM_API_KEY=...
ASSEMBLYAI_API_KEY=...

# OpenRouter (free models)
OPENROUTER_API_KEY=sk-or-...
```
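
A missing key may otherwise surface only as an authentication error once a stream is live. A minimal startup check, using a hypothetical `requireEnv` helper, might look like this:

```javascript
// Hypothetical helper: fails fast when required variables are unset or blank
function requireEnv(names, env = process.env) {
  const missing = names.filter(name => !env[name] || env[name].trim() === "");
  if (missing.length > 0) {
    throw new Error(`Missing environment variables: ${missing.join(", ")}`);
  }
}
```

List only what the chosen integration needs, for example `requireEnv(["ZM_RTMS_CLIENT", "ZM_RTMS_SECRET", "DEEPGRAM_API_KEY"])`.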

## Free AI Model Considerations

Free models (Gemma, Qwen, DeepSeek via OpenRouter) come with these limitations:

| Limitation | Impact | Solution |
|------------|--------|----------|
| No image support | Can't analyze screen shares | Use a paid model or skip image analysis |
| Context limits | Long transcripts may fail | Chunk transcripts, summarize incrementally |
| Rate limiting | May get 429 errors | Implement retry with backoff, stagger requests |
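
For context limits, a transcript can be split on line boundaries so no speaker turn is cut in half. This sketch uses character count as a rough stand-in for tokens, which is an assumption; `chunkTranscript` and `maxChars` are hypothetical names.

```javascript
// Hypothetical helper: groups transcript lines into chunks of at most maxChars.
// Assumption: character count approximates token count closely enough.
function chunkTranscript(lines, maxChars) {
  const chunks = [];
  let current = "";

  for (const line of lines) {
    const candidate = current ? `${current}\n${line}` : line;
    if (candidate.length > maxChars && current) {
      chunks.push(current);
      current = line;
    } else {
      // A single line longer than maxChars is kept whole
      current = candidate;
    }
  }

  if (current) chunks.push(current);
  return chunks;
}
```

Summarize each chunk separately, then summarize the partial summaries to get one result.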

**Recommended for production**: OpenRouter with `google/gemini-2.5-pro`, which supports vision and XML tagging.
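
For 429 errors, a sketch of exponential backoff with random jitter (which also staggers concurrent requests) around an OpenRouter call follows. The helper names, retry settings, and the OpenAI-compatible endpoint URL are assumptions to verify against the OpenRouter documentation.

```javascript
const sleep = (ms) => new Promise(resolve => setTimeout(resolve, ms));

// Hypothetical helper: retries on HTTP 429 with exponential backoff and full jitter
async function fetchWithBackoff(url, options, { retries = 4, baseMs = 500, fetchImpl = fetch } = {}) {
  for (let attempt = 0; ; attempt++) {
    const response = await fetchImpl(url, options);
    if (response.status !== 429 || attempt >= retries) return response;

    // Wait a random time up to baseMs * 2^attempt
    await sleep(Math.random() * baseMs * 2 ** attempt);
  }
}

// Hypothetical helper. Assumption: OpenAI-compatible endpoint and response shape.
async function askOpenRouter(prompt) {
  const response = await fetchWithBackoff('https://openrouter.ai/api/v1/chat/completions', {
    method: 'POST',
    headers: {
      'Authorization': `Bearer ${process.env.OPENROUTER_API_KEY}`,
      'Content-Type': 'application/json'
    },
    body: JSON.stringify({
      model: 'google/gemini-2.5-pro',
      messages: [{ role: 'user', content: prompt }]
    })
  });

  if (!response.ok) throw new Error(`OpenRouter request failed: ${response.status}`);
  const data = await response.json();
  return data.choices[0].message.content;
}
```

After the last retry the 429 response is returned as is, so the caller decides whether to drop the request or queue it.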

## Next Steps

- **[SDK Quickstart](sdk-quickstart.md)** - Basic RTMS setup
- **[Manual WebSocket](manual-websocket.md)** - Protocol details
- **[Media Types](../references/media-types.md)** - Audio/video configuration
