# Manual WebSocket Implementation

Full RTMS protocol implementation without the SDK. Use this for:
- Languages without SDK support
- Custom protocol requirements
- Learning the underlying protocol

## Overview

RTMS requires two WebSocket connections:
1. **Signaling WebSocket** - Control plane (handshake, heartbeat, start/stop)
2. **Media WebSocket** - Data plane (audio, video, transcript, chat, share)

## Complete Implementation

```javascript
const WebSocket = require('ws');
const crypto = require('crypto');
const express = require('express');

// HTTP server; JSON request bodies are parsed into req.body
const app = express();
const jsonBodyParser = express.json();
app.use(jsonBodyParser);

// Credentials, read from the environment
const {
  ZOOM_CLIENT_ID: CLIENT_ID,
  ZOOM_CLIENT_SECRET: CLIENT_SECRET,
  ZOOM_SECRET_TOKEN: SECRET_TOKEN
} = process.env;

// Per-stream state; every map is keyed by rtms_stream_id
const activeSessions = new Map();       // -> { idValue, startTime }
const signalingConnections = new Map(); // -> signaling WebSocket
const mediaConnections = new Map();     // -> media WebSocket
const activeVideoUsers = new Map();     // -> Set of user_id with video on

// ============================================
// SIGNATURE GENERATION
// Uses meeting_uuid for meetings/webinars, session_id for Video SDK
// ============================================

/**
 * Builds the handshake signature: a hex HMAC-SHA256 of
 * "clientId,idValue,streamId" keyed with the client secret.
 *
 * @param {string} clientId - App client ID.
 * @param {string} idValue - meeting_uuid or session_id.
 * @param {string} streamId - rtms_stream_id.
 * @param {string} clientSecret - HMAC key.
 * @returns {string} Hex-encoded digest.
 */
function generateSignature(clientId, idValue, streamId, clientSecret) {
  const hmac = crypto.createHmac('sha256', clientSecret);
  hmac.update(`${clientId},${idValue},${streamId}`);
  return hmac.digest('hex');
}

// ============================================
// WEBHOOK HANDLER
// ============================================

const RTMS_EVENTS = ['meeting.rtms_started', 'webinar.rtms_started', 'session.rtms_started'];
const RTMS_STOP_EVENTS = ['meeting.rtms_stopped', 'webinar.rtms_stopped', 'session.rtms_stopped'];

app.post('/webhook', (req, res) => {
  // CRITICAL: Respond 200 IMMEDIATELY before any processing!
  res.status(200).send();
  
  const { event, payload } = req.body;
  
  // Handle URL validation challenge
  if (event === 'endpoint.url_validation') {
    const hash = crypto
      .createHmac('sha256', SECRET_TOKEN)
      .update(payload.plainToken)
      .digest('hex');
    return res.json({ 
      plainToken: payload.plainToken, 
      encryptedToken: hash 
    });
  }
  
  // Handle RTMS events (meetings, webinars, and Video SDK)
  if (RTMS_EVENTS.includes(event)) {
    handleRTMSStarted(payload.object);
  } else if (RTMS_STOP_EVENTS.includes(event)) {
    handleRTMSStopped(payload.object);
  }
});

// ============================================
// RTMS START HANDLER
// ============================================

/**
 * Registers a newly started stream and opens its signaling connection.
 * Streams that are already registered are ignored.
 *
 * @param {object} payload - Reads rtms_stream_id, server_urls, and
 *   meeting_uuid or session_id.
 */
function handleRTMSStarted(payload) {
  const streamId = payload.rtms_stream_id;
  const signalingUrl = payload.server_urls;
  // Meetings/webinars carry meeting_uuid; Video SDK carries session_id
  const idValue = payload.meeting_uuid || payload.session_id;

  if (!activeSessions.has(streamId)) {
    activeSessions.set(streamId, { idValue, startTime: Date.now() });
    connectToSignaling(idValue, streamId, signalingUrl);
  } else {
    console.log('Already connected to this stream, ignoring');
  }
}

// ============================================
// SIGNALING WEBSOCKET
// ============================================

/**
 * Opens the signaling WebSocket, sends the handshake on open, and forwards
 * each parsed message to handleSignalingMessage.
 *
 * @param {string} idValue - meeting_uuid or session_id.
 * @param {string} streamId - rtms_stream_id; key in signalingConnections.
 * @param {string} serverUrl - Signaling WebSocket URL.
 */
function connectToSignaling(idValue, streamId, serverUrl) {
  console.log('Connecting to signaling:', serverUrl);

  const signature = generateSignature(CLIENT_ID, idValue, streamId, CLIENT_SECRET);
  const ws = new WebSocket(serverUrl);

  signalingConnections.set(streamId, ws);

  ws.on('open', () => {
    console.log('Signaling connected, sending handshake');

    ws.send(JSON.stringify({
      msg_type: 1,                    // SIGNALING_HAND_SHAKE_REQ
      protocol_version: 1,
      meeting_uuid: idValue,          // Works for both meeting_uuid and session_id
      rtms_stream_id: streamId,
      sequence: Math.floor(Math.random() * 1000000),
      signature,
      media_type: 9                   // AUDIO(1) | TRANSCRIPT(8)
    }));
  });

  ws.on('message', (data) => {
    let msg;
    try {
      msg = JSON.parse(data.toString());
    } catch (error) {
      // Skip the malformed frame instead of letting the exception escape the listener
      console.error('Ignoring malformed signaling message:', error);
      return;
    }
    handleSignalingMessage(msg, idValue, streamId);
  });

  ws.on('close', (code, reason) => {
    console.log('Signaling closed:', code, reason.toString());
    signalingConnections.delete(streamId);
    // Implement reconnection logic if needed
  });

  ws.on('error', (error) => {
    console.error('Signaling error:', error);
  });
}

/**
 * Reacts to one parsed signaling message; unknown msg_type values are ignored.
 *
 * @param {object} msg - Parsed signaling message.
 * @param {string} idValue - meeting_uuid or session_id.
 * @param {string} streamId - rtms_stream_id.
 */
function handleSignalingMessage(msg, idValue, streamId) {
  const type = msg.msg_type;

  if (type === 2) {          // SIGNALING_HAND_SHAKE_RESP
    if (msg.status_code !== 0) {
      console.error('Signaling handshake failed:', msg.status_code);
      return;
    }
    console.log('Signaling handshake success');
    // The response carries the media server URL to connect to next
    connectToMedia(idValue, streamId, msg.media_server.server_urls.all);
  } else if (type === 6) {   // EVENT_UPDATE
    handleEventUpdate(msg, streamId);
  } else if (type === 8) {   // STREAM_STATE_UPDATE
    console.log('Stream state:', msg.state);
  } else if (type === 9) {   // SESSION_STATE_UPDATE
    console.log('Session state:', msg.state);
  } else if (type === 12) {  // KEEP_ALIVE_REQ
    const socket = signalingConnections.get(streamId);
    if (!socket) return;
    // KEEP_ALIVE_RESP echoes the request's timestamp
    const pong = { msg_type: 13, timestamp: msg.timestamp };
    socket.send(JSON.stringify(pong));
  }
}

function handleEventUpdate(msg, streamId) {
  const eventType = msg.event?.event_type ?? msg.event_type;
  const participants = msg.event?.participants ?? [];

  switch (eventType) {
    case 2:  // ACTIVE_SPEAKER_CHANGE
      console.log('Active speaker:', msg.user_name);
      break;
    case 3:  // PARTICIPANT_JOIN
      console.log('Participant joined:', msg.user_name);
      break;
    case 4:  // PARTICIPANT_LEAVE
      console.log('Participant left:', msg.user_name);
      break;
    case 5:  // SHARING_START
      console.log('Sharing started by:', msg.user_name);
      break;
    case 6:  // SHARING_STOP
      console.log('Sharing stopped');
      break;
    case 8:  // PARTICIPANT_VIDEO_ON
      for (const participant of participants) {
        const set = activeVideoUsers.get(streamId) || new Set();
        set.add(participant.user_id);
        activeVideoUsers.set(streamId, set);
      }
      break;
    case 9:  // PARTICIPANT_VIDEO_OFF
      for (const participant of participants) {
        activeVideoUsers.get(streamId)?.delete(participant.user_id);
      }
      break;
  }
}

// ============================================
// MEDIA WEBSOCKET
// ============================================

/**
 * Opens the media WebSocket, sends the data handshake (audio + transcript) on
 * open, and forwards each parsed message to handleMediaMessage.
 *
 * @param {string} idValue - meeting_uuid or session_id.
 * @param {string} streamId - rtms_stream_id; key in mediaConnections.
 * @param {string} mediaUrl - Media WebSocket URL.
 */
function connectToMedia(idValue, streamId, mediaUrl) {
  console.log('Connecting to media:', mediaUrl);

  const signature = generateSignature(CLIENT_ID, idValue, streamId, CLIENT_SECRET);
  const ws = new WebSocket(mediaUrl);

  mediaConnections.set(streamId, ws);

  ws.on('open', () => {
    console.log('Media connected, sending handshake');

    ws.send(JSON.stringify({
      msg_type: 3,                    // DATA_HAND_SHAKE_REQ
      protocol_version: 1,
      meeting_uuid: idValue,          // Works for both meeting_uuid and session_id
      rtms_stream_id: streamId,
      signature,
      media_type: 9,                  // AUDIO(1) | TRANSCRIPT(8)
      payload_encryption: false,
      media_params: {
        audio: {
          content_type: 2,            // RAW_AUDIO
          sample_rate: 1,             // 16kHz
          channel: 1,                 // Mono
          codec: 1,                   // L16 (PCM)
          data_opt: 1,                // Mixed stream
          send_rate: 20               // 20ms chunks
        },
        transcript: {
          content_type: 5,            // TEXT
          src_language: 9,            // English
          enable_lid: false           // Fixed language, no auto-switch
        }
      }
    }));
  });

  ws.on('message', (data) => {
    let msg;
    try {
      msg = JSON.parse(data.toString());
    } catch (error) {
      // Skip the malformed frame instead of letting the exception escape the listener
      console.error('Ignoring malformed media message:', error);
      return;
    }
    handleMediaMessage(msg, streamId);
  });

  ws.on('close', (code, reason) => {
    console.log('Media closed:', code, reason.toString());
    mediaConnections.delete(streamId);
  });

  ws.on('error', (error) => {
    console.error('Media error:', error);
  });
}

/**
 * Reacts to one parsed media-socket message; unknown msg_type values are ignored.
 *
 * @param {object} msg - Parsed media message.
 * @param {string} streamId - rtms_stream_id.
 */
function handleMediaMessage(msg, streamId) {
  // Sends body as JSON on the stream's socket, if one is registered
  const sendVia = (connections, body) => {
    const socket = connections.get(streamId);
    if (socket) socket.send(JSON.stringify(body));
  };
  const type = msg.msg_type;

  if (type === 4) {          // DATA_HAND_SHAKE_RESP
    if (msg.status_code !== 0) {
      console.error('Media handshake failed:', msg.status_code);
      return;
    }
    console.log('Media handshake success, sending client ready');
    // CLIENT_READY_ACK goes out on the signaling socket, not the media socket
    sendVia(signalingConnections, { msg_type: 7, rtms_stream_id: streamId });
  } else if (type === 12) {  // KEEP_ALIVE_REQ -> KEEP_ALIVE_RESP
    sendVia(mediaConnections, { msg_type: 13, timestamp: msg.timestamp });
  } else if (type === 14) {  // MEDIA_DATA_AUDIO
    handleAudioData(msg);
  } else if (type === 15) {  // MEDIA_DATA_VIDEO
    handleVideoData(msg);
  } else if (type === 16) {  // MEDIA_DATA_SHARE
    handleShareData(msg);
  } else if (type === 17) {  // MEDIA_DATA_TRANSCRIPT
    handleTranscriptData(msg);
  } else if (type === 18) {  // MEDIA_DATA_CHAT
    handleChatData(msg);
  }
}

// ============================================
// MEDIA DATA HANDLERS
// ============================================

function handleAudioData(msg) {
  const audioBuffer = Buffer.from(msg.content, 'base64');
  console.log(`Audio: ${audioBuffer.length} bytes from ${msg.user_name || 'mixed'}`);
  
  // Process audio:
  // - Send to transcription service
  // - Save to file
  // - Stream to output
}

function handleVideoData(msg) {
  const videoBuffer = Buffer.from(msg.content, 'base64');
  console.log(`Video: ${videoBuffer.length} bytes from ${msg.user_name}`);
  
  // Process video:
  // - Decode H.264/JPG
  // - Save frames
  // - AI analysis
}

function handleShareData(msg) {
  const shareBuffer = Buffer.from(msg.content, 'base64');
  console.log(`Share: ${shareBuffer.length} bytes from ${msg.user_name}`);
}

function handleTranscriptData(msg) {
  console.log(`[${msg.user_name}]: ${msg.content}`);
  
  // Save transcript, process with AI, etc.
}

function handleChatData(msg) {
  console.log(`[Chat] ${msg.user_name}: ${msg.content}`);
}

// ============================================
// RTMS STOP HANDLER
// ============================================

/**
 * Closes both sockets of a stopped stream and drops all of its per-stream state.
 *
 * @param {object} payload - Reads rtms_stream_id.
 */
function handleRTMSStopped(payload) {
  const streamId = payload.rtms_stream_id;

  console.log('RTMS stopped:', streamId);

  // Close connections; 1000 (normal closure) marks the close as intentional
  signalingConnections.get(streamId)?.close(1000);
  mediaConnections.get(streamId)?.close(1000);

  // Cleanup
  signalingConnections.delete(streamId);
  mediaConnections.delete(streamId);
  activeSessions.delete(streamId);
  activeVideoUsers.delete(streamId);
}

// ============================================
// START SERVER
// ============================================

// Listen on the PORT environment variable, or 3000 when it is unset or empty
const PORT = process.env.PORT ? process.env.PORT : 3000;
const logListening = () => console.log(`RTMS server running on port ${PORT}`);
app.listen(PORT, logListening);
```

## Message Type Reference

### Signaling Messages

| msg_type | Name | Direction | Description |
|----------|------|-----------|-------------|
| 1 | SIGNALING_HAND_SHAKE_REQ | Client -> Server | Initial handshake |
| 2 | SIGNALING_HAND_SHAKE_RESP | Server -> Client | Handshake response with media URL |
| 5 | EVENT_SUBSCRIPTION | Client -> Server | Subscribe to events |
| 6 | EVENT_UPDATE | Server -> Client | Event notification |
| 7 | CLIENT_READY_ACK | Client -> Server | Ready to receive media |
| 8 | STREAM_STATE_UPDATE | Server -> Client | Stream state changed |
| 9 | SESSION_STATE_UPDATE | Server -> Client | Session state changed |
| 12 | KEEP_ALIVE_REQ | Server -> Client | Heartbeat ping |
| 13 | KEEP_ALIVE_RESP | Client -> Server | Heartbeat pong |

### Media Messages

| msg_type | Name | Direction | Description |
|----------|------|-----------|-------------|
| 3 | DATA_HAND_SHAKE_REQ | Client -> Server | Media handshake with params |
| 4 | DATA_HAND_SHAKE_RESP | Server -> Client | Media handshake response |
| 12 | KEEP_ALIVE_REQ | Server -> Client | Heartbeat ping |
| 13 | KEEP_ALIVE_RESP | Client -> Server | Heartbeat pong |
| 14 | MEDIA_DATA_AUDIO | Server -> Client | Audio data |
| 15 | MEDIA_DATA_VIDEO | Server -> Client | Video data |
| 16 | MEDIA_DATA_SHARE | Server -> Client | Screen share data |
| 17 | MEDIA_DATA_TRANSCRIPT | Server -> Client | Transcript data |
| 18 | MEDIA_DATA_CHAT | Server -> Client | Chat message |

## Media Parameters

### Audio Parameters

```javascript
// Value of media_params.audio in DATA_HAND_SHAKE_REQ (msg_type 3)
{
  content_type: 2,     // 1=RTP, 2=RAW_AUDIO
  sample_rate: 1,      // 0=8kHz, 1=16kHz, 2=32kHz, 3=48kHz
  channel: 1,          // 1=Mono, 2=Stereo (OPUS only)
  codec: 1,            // 1=L16, 2=G.711, 3=G.722, 4=OPUS
  data_opt: 1,         // 1=Mixed, 2=Multi-streams
  send_rate: 20        // Chunk size in ms (multiple of 20)
}

/**
 * Sends VIDEO_SUBSCRIPTION_REQ for one participant over the signaling socket.
 * Does nothing when the stream has no signaling connection.
 *
 * @param {string} streamId - rtms_stream_id.
 * @param {*} userId - Sent as user_id.
 */
function subscribeToParticipantVideo(streamId, userId) {
  const socket = signalingConnections.get(streamId);

  if (socket) {
    const request = {
      msg_type: 28, // VIDEO_SUBSCRIPTION_REQ
      user_id: userId,
      subscribe: true,
      timestamp: Date.now()
    };
    socket.send(JSON.stringify(request));
  }
}

/**
 * Sends STREAM_CLOSE_REQ over the signaling socket.
 * Does nothing when the stream has no signaling connection.
 *
 * @param {string} streamId - rtms_stream_id.
 */
function closeStream(streamId) {
  const socket = signalingConnections.get(streamId);

  if (socket) {
    // 21 = STREAM_CLOSE_REQ
    const request = { msg_type: 21, rtms_stream_id: streamId };
    socket.send(JSON.stringify(request));
  }
}
```

## March 2026 Notes

- The new `PARTICIPANT_VIDEO_ON` / `PARTICIPANT_VIDEO_OFF` events tell you which participants currently have subscribable camera streams.
- To receive one participant camera feed, use `VIDEO_SINGLE_INDIVIDUAL_STREAM` in the video media handshake and then send `VIDEO_SUBSCRIPTION_REQ`.
- RTMS currently supports only **one** individual participant video stream at a time. A new subscription replaces the previous one.
- `STREAM_CLOSE_REQ` / `STREAM_CLOSE_RESP` let the backend terminate a stream cleanly.
- Exact numeric values:
  - `PARTICIPANT_VIDEO_ON = 8`
  - `PARTICIPANT_VIDEO_OFF = 9`
  - `STREAM_CLOSE_REQ = 21`
  - `STREAM_CLOSE_RESP = 22`
  - `VIDEO_SUBSCRIPTION_REQ = 28`
  - `VIDEO_SUBSCRIPTION_RESP = 29`

### Video Parameters

```javascript
{
  content_type: 3,     // 3=RAW_VIDEO
  codec: 7,            // 5=JPG, 6=PNG, 7=H.264
  resolution: 2,       // 1=SD, 2=HD, 3=FHD, 4=QHD
  fps: 25,             // 1-30 (JPG/PNG max 5)
  data_opt: 3          // 3=Single active speaker
}
```

### Screen Share Parameters

```javascript
{
  content_type: 3,     // 3=RAW_VIDEO
  codec: 5,            // 5=JPG, 6=PNG, 7=H.264
  resolution: 3,       // 1=SD, 2=HD, 3=FHD, 4=QHD
  fps: 1               // 1-30 (JPG/PNG max 1)
}
```

### Transcript Parameters

```javascript
// Value of media_params.transcript in DATA_HAND_SHAKE_REQ (msg_type 3)
{
  content_type: 5,     // 5=TEXT
  src_language: 9,     // 9=English
  enable_lid: false    // Fixed language, no auto-switch
}
```

## Status Codes

| Code | Name | Description |
|------|------|-------------|
| 0 | STATUS_OK | Success |
| 3 | STATUS_INVALID_SIGNATURE | Invalid signature |
| 8 | STATUS_DUPLICATE_SIGNAL_REQUEST | Duplicate signaling connection |
| 16 | STATUS_DUPLICATE_MEDIA_DATA_CONNECTION | Duplicate media connection |
| 40 | STATUS_INVALID_RTMS_SESSION_ID | Invalid RTMS session ID |
| 43 | STATUS_INVALID_MEDIA_TRANSCRIPT_SROUCE_LANGUAGE | Invalid transcript source language |

See [Data Types](../references/data-types.md) for complete list.

## Error Handling

```javascript
// Implement exponential backoff for reconnection (1s, doubling up to 30s).
// `ws` and `reconnect` are supplied by your connection code.
const INITIAL_RETRY_DELAY = 1000;
const MAX_RETRY_DELAY = 30000;
let retryDelay = INITIAL_RETRY_DELAY;

ws.on('open', () => {
  // Start over after a successful connection so a later drop retries quickly
  retryDelay = INITIAL_RETRY_DELAY;
});

ws.on('close', (code, reason) => {
  console.log('Connection closed:', code, reason.toString());

  // Don't reconnect if intentionally closed
  if (code === 1000) return;

  setTimeout(() => {
    reconnect();
  }, retryDelay);

  retryDelay = Math.min(retryDelay * 2, MAX_RETRY_DELAY);
});

ws.on('error', (error) => {
  console.error('WebSocket error:', error);
  // Connection will close, triggering reconnection
});
```

## Gap-Filled Audio Recording

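Fill gaps in the audio stream with silence so the recording plays back continuously. This variant needs a `lastTimestamps` map (keyed by stream ID) and a `writeToFile` function that you define, and `handleMediaMessage` must pass `streamId` as the second argument: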

```javascript
function handleAudioData(msg, streamId) {
  const now = msg.timestamp;
  const last = lastTimestamps.get(streamId) || now;
  const gap = now - last;
  
  // Fill gaps >= 500ms with silence
  if (gap >= 500) {
    const silentFrames = Math.floor(gap / 20);
    console.log(`Filling ${silentFrames} silent frames`);
    
    for (let i = 0; i < silentFrames; i++) {
      const silentFrame = Buffer.alloc(640); // 20ms @ 16kHz mono
      writeToFile(silentFrame);
    }
  }
  
  lastTimestamps.set(streamId, now);
  
  const audioBuffer = Buffer.from(msg.content, 'base64');
  writeToFile(audioBuffer);
}
```

## Next Steps

- **[SDK Quickstart](sdk-quickstart.md)** - The SDK handles this protocol complexity for you
- **[AI Integration](ai-integration.md)** - Transcription and analysis
- **[Data Types](../references/data-types.md)** - All enums and constants
