# RTMS Bot (Real-Time Media Streams)

Build resilient RTMS bots that access meeting audio, video, transcription, screen share, and chat without joining as a visible participant.

## Overview

RTMS bots are invisible, read-only services that subscribe to meeting media streams over WebSockets. They do NOT appear in the participant list.

**Use this approach when:**
- You only need to observe/transcribe (no interaction needed)
- You want invisible operation
- You're processing external meetings (with permission)
- You want minimal resource usage

**Alternative:** See [Meeting SDK Bot (Linux)](../../meeting-sdk/linux/meeting-sdk-bot.md) for visible participant bots with full meeting control.

## Architecture

```
┌─────────────────────────────────────────────────────────────────────┐
│                            RTMS BOT FLOW                            │
└─────────────────────────────────────────────────────────────────────┘

┌─────────────────────────────────────────────────────────────────────┐
│ 1. Trigger RTMS: REST API or In-Meeting Start                       │
│    └── POST /meetings/{meetingId}/rtms                              │
│    └── Or: Start RTMS manually from Zoom client                     │
└────────────────────────────┬────────────────────────────────────────┘
                             │
                             ▼
┌─────────────────────────────────────────────────────────────────────┐
│ 2. Wait for Webhook: meeting.rtms_started                           │
│    └── Zoom sends signaling + media WebSocket URLs                  │
│    └── No webhook = RTMS unavailable (no polling fallback)          │
└────────────────────────────┬────────────────────────────────────────┘
                             │
                             ▼
┌─────────────────────────────────────────────────────────────────────┐
│ 3. Connect: Signaling WebSocket (Handshake with HMAC)               │
│    └── Generate HMAC-SHA256 signature                               │
│    └── Send handshake message                                       │
│    └── Receive session confirmation                                 │
└────────────────────────────┬────────────────────────────────────────┘
                             │
                             ▼
┌─────────────────────────────────────────────────────────────────────┐
│ 4. Connect: Media WebSocket (Subscribe to Streams)                  │
│    └── Subscribe to: audio, video, transcription, share, chat       │
│    └── Send keep-alive pings                                        │
└────────────────────────────┬────────────────────────────────────────┘
                             │
                             ▼
┌─────────────────────────────────────────────────────────────────────┐
│ 5. Process Media Data                                               │
│    └── Audio: Opus/PCM streams per speaker                          │
│    └── Video: H.264 encoded frames                                  │
│    └── Transcription: Real-time text with speaker labels            │
└────────────────────────────┬────────────────────────────────────────┘
                             │
                             ▼
┌─────────────────────────────────────────────────────────────────────┐
│ 6. Mid-Stream: Connection Monitoring                                │
│    └── Detect WebSocket close → Exponential backoff retry           │
│    └── Stop after N reconnection attempts                           │
└─────────────────────────────────────────────────────────────────────┘
```

## Skills Required

| Skill | Purpose |
|-------|---------|
| **zoom-rest-api** | Trigger RTMS start (optional - can also start manually) |
| **rtms** | WebSocket connection, media processing |
| **webhooks** | Receive `meeting.rtms_started` event |

## Prerequisites

- Zoom app with RTMS features enabled
- Webhook endpoint (HTTPS, publicly accessible)
- Event subscriptions: `meeting.rtms_started`, `meeting.rtms_stopped`
- Scopes: `meeting:read:admin`, `meeting:write:admin` (if triggering via API)
- RTMS SDK or native WebSocket implementation

## Configuration

### Retry Parameters (Customizable)

```javascript
// config.js or environment variables
const rtmsConfig = {
    // WebSocket connection (initial)
    connection_timeout_ms: 10000,        // Handshake timeout (default: 10s)
    connection_max_attempts: 5,          // Max connection attempts (default: 5)
    connection_retry_delay_ms: 5000,     // Constant retry: 5s (default: 5s)
    
    // Mid-stream reconnection (network failures)
    reconnect_max_attempts: 3,           // Max reconnection attempts (default: 3)
    reconnect_base_delay_ms: 2000,       // Initial delay: 2s (default: 2s)
    // Exponential backoff: 2s, 4s, 8s...
    
    // Keep-alive ping
    keepalive_interval_ms: 5000,         // Send ping every 5s (default: 5s, min: 3s)
    keepalive_timeout_ms: 15000,         // Expect pong within 15s (default: 15s)
    
    // Webhook wait timeout
    webhook_wait_timeout_ms: 300000      // Wait 5min for webhook (default: 5min)
};

// Load from environment variables (recommended for production)
function loadConfig() {
    return {
        connection_timeout_ms: 
            parseInt(process.env.RTMS_CONNECTION_TIMEOUT_MS) || 10000,
        connection_max_attempts: 
            parseInt(process.env.RTMS_CONNECTION_MAX_ATTEMPTS) || 5,
        connection_retry_delay_ms: 
            parseInt(process.env.RTMS_CONNECTION_RETRY_DELAY_MS) || 5000,
        reconnect_max_attempts: 
            parseInt(process.env.RTMS_RECONNECT_MAX_ATTEMPTS) || 3,
        reconnect_base_delay_ms: 
            parseInt(process.env.RTMS_RECONNECT_BASE_DELAY_MS) || 2000,
        keepalive_interval_ms: 
            Math.max(parseInt(process.env.RTMS_KEEPALIVE_INTERVAL_MS) || 5000, 3000),
        keepalive_timeout_ms: 
            parseInt(process.env.RTMS_KEEPALIVE_TIMEOUT_MS) || 15000,
        webhook_wait_timeout_ms: 
            parseInt(process.env.RTMS_WEBHOOK_WAIT_TIMEOUT_MS) || 300000
    };
}
```

### Customization Guide

| Parameter | Default | When to Increase | When to Decrease |
|-----------|---------|------------------|------------------|
| `connection_max_attempts` | 5 | Slow/congested networks | Fast failure detection needed |
| `connection_retry_delay_ms` | 5000 (5s) | High network latency | Local network, low latency |
| `reconnect_max_attempts` | 3 | Critical meetings, unstable network | Cost-sensitive, batch processing |
| `reconnect_base_delay_ms` | 2000 (2s) | International connections | Local network |
| `keepalive_interval_ms` | 5000 (5s) | Aggressive connection monitoring | Reduce bandwidth overhead |
| `webhook_wait_timeout_ms` | 300000 (5min) | Meetings may start late | Fast failure detection |

**Recommended Ranges:**
- Connection attempts: 3-10
- Connection retry delay: 2s-15s
- Reconnect attempts: 2-5
- Reconnect base delay: 1s-5s
- Keep-alive interval: 3s-30s (min: 3s per Zoom docs); keep it well below `keepalive_timeout_ms`
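
These ranges can be checked at startup so a bad environment variable surfaces before the first meeting. This is a minimal sketch: `checkConfig` is a hypothetical helper, the bounds are copied from the list above, and it returns warnings instead of throwing because a dev setup may fall outside the ranges on purpose.

```javascript
// Bounds from "Recommended Ranges": [min, max] inclusive, times in ms
const RECOMMENDED_RANGES = {
    connection_max_attempts: [3, 10],
    connection_retry_delay_ms: [2000, 15000],
    reconnect_max_attempts: [2, 5],
    reconnect_base_delay_ms: [1000, 5000],
    keepalive_interval_ms: [3000, 30000]
};

// Hypothetical helper: returns a list of warnings (empty when the config looks sane)
function checkConfig(config) {
    const warnings = [];

    for (const [key, [min, max]] of Object.entries(RECOMMENDED_RANGES)) {
        const value = config[key];
        // The negated form also flags undefined and NaN
        if (!(value >= min && value <= max)) {
            warnings.push(`${key}=${value} is outside ${min}-${max}`);
        }
    }

    // A timeout no longer than the ping interval can expire before any pong arrives
    if (config.keepalive_timeout_ms <= config.keepalive_interval_ms) {
        warnings.push('keepalive_timeout_ms should exceed keepalive_interval_ms');
    }

    return warnings;
}
```

Usage: `checkConfig(loadConfig()).forEach((w) => console.warn('[CONFIG]', w));`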

**Examples:**

```bash
# High-priority production bot (aggressive)
export RTMS_CONNECTION_MAX_ATTEMPTS=10
export RTMS_CONNECTION_RETRY_DELAY_MS=3000      # 3s
export RTMS_RECONNECT_MAX_ATTEMPTS=5
export RTMS_RECONNECT_BASE_DELAY_MS=1000        # 1s
export RTMS_KEEPALIVE_INTERVAL_MS=3000          # 3s (minimum)

# Cost-sensitive batch processing (conservative)
export RTMS_CONNECTION_MAX_ATTEMPTS=3
export RTMS_CONNECTION_RETRY_DELAY_MS=10000     # 10s
export RTMS_RECONNECT_MAX_ATTEMPTS=2
export RTMS_RECONNECT_BASE_DELAY_MS=5000        # 5s
export RTMS_KEEPALIVE_INTERVAL_MS=15000         # 15s
export RTMS_KEEPALIVE_TIMEOUT_MS=45000          # 45s (must exceed the interval)

# Development/testing (fail fast)
export RTMS_CONNECTION_MAX_ATTEMPTS=2
export RTMS_CONNECTION_RETRY_DELAY_MS=2000      # 2s
export RTMS_RECONNECT_MAX_ATTEMPTS=1
export RTMS_RECONNECT_BASE_DELAY_MS=1000        # 1s
export RTMS_WEBHOOK_WAIT_TIMEOUT_MS=60000       # 1min
```

## Step 1: Trigger RTMS (Optional - REST API)

You can start RTMS programmatically or manually from the Zoom client.

### Option A: REST API Trigger

```bash
# Start RTMS for a meeting (replace {meetingId} and YOUR_ACCESS_TOKEN)
curl -X POST "https://api.zoom.us/v2/meetings/{meetingId}/rtms" \
  -H "Authorization: Bearer YOUR_ACCESS_TOKEN" \
  -H "Content-Type: application/json" \
  -d '{
    "type": "meeting"
  }'
```

**Response:**
```json
{
  "rtms_id": "abc123def456",
  "status": "starting"
}
```
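
The same call can be wrapped as the `triggerRTMSStart()` function used in the complete bot example. This sketch copies the path and body from the `curl` command above, so confirm them against the current Zoom API reference. It assumes Node.js 18+ (global `fetch`); the `ZOOM_ACCESS_TOKEN` variable and the `fetchImpl` parameter are hypothetical.

```javascript
// Sketch: path and body are taken from the curl example, not verified independently.
// ZOOM_ACCESS_TOKEN is an assumed env var name; fetchImpl exists so tests can stub it.
async function triggerRTMSStart(
    meetingId,
    accessToken = process.env.ZOOM_ACCESS_TOKEN,
    fetchImpl = fetch
) {
    const url = `https://api.zoom.us/v2/meetings/${encodeURIComponent(meetingId)}/rtms`;

    const response = await fetchImpl(url, {
        method: 'POST',
        headers: {
            Authorization: `Bearer ${accessToken}`,
            'Content-Type': 'application/json'
        },
        body: JSON.stringify({ type: 'meeting' })
    });

    // fetch does not reject on HTTP errors, so check the status explicitly
    if (!response.ok) {
        throw new Error(`RTMS start failed: ${response.status} ${await response.text()}`);
    }

    return response.json();
}
```

A successful response only means the start was requested; the connection details still arrive through the webhook.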

### Option B: Manual Start (In-Meeting)

The host clicks **Apps** → Your RTMS App → **Start RTMS**.

**Both options trigger the same webhook:** `meeting.rtms_started`

## Step 2: Wait for Webhook (Required)

**CRITICAL:** RTMS requires a webhook. There is NO polling alternative. If the webhook doesn't arrive, RTMS is unavailable.

### Webhook Handler

```javascript
const express = require('express');
const crypto = require('crypto');
const app = express();

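const config = loadConfig();
// Secret token from your Zoom Marketplace app (the env var name is an assumption)
const WEBHOOK_SECRET_TOKEN = process.env.WEBHOOK_SECRET_TOKEN;
const pendingConnections = new Map();  // meetingUuid -> waiter for the webhook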

app.post('/webhook', express.json(), async (req, res) => {
    // 1. Verify webhook signature
    const signature = req.headers['x-zm-signature'];
    const timestamp = req.headers['x-zm-request-timestamp'];
    
    if (!verifyWebhookSignature(req.body, signature, timestamp)) {
        return res.status(403).send('Invalid signature');
    }
    
    // 2. Respond immediately (Zoom expects 200 within 3s)
    res.status(200).send();
    
    // 3. Process webhook asynchronously
    const event = req.body;
    
    if (event.event === 'meeting.rtms_started') {
        console.log('[WEBHOOK] RTMS started for meeting:', event.payload.object.uuid);
        
        const rtmsInfo = {
            meetingUuid: event.payload.object.uuid,
            signalingUrl: event.payload.object.signaling_url,
            mediaUrl: event.payload.object.media_url,
            sessionKey: event.payload.object.session_key
        };
        
        // Notify waiting connection
        const waiter = pendingConnections.get(rtmsInfo.meetingUuid);
        if (waiter) {
            waiter.resolve(rtmsInfo);
            pendingConnections.delete(rtmsInfo.meetingUuid);
        } else {
            // No waiter - proactive start
            connectToRTMS(rtmsInfo);
        }
    }
});

function verifyWebhookSignature(body, signature, timestamp) {
    const message = `v0:${timestamp}:${JSON.stringify(body)}`;
    const hmac = crypto.createHmac('sha256', WEBHOOK_SECRET_TOKEN);
    const computed = 'v0=' + hmac.update(message).digest('hex');
    return crypto.timingSafeEqual(
        Buffer.from(signature),
        Buffer.from(computed)
    );
}
```
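
Zoom validates a webhook endpoint by sending an `endpoint.url_validation` event and expecting the token back alongside its HMAC. The handler above replies with an empty body, so it would not pass that check. A minimal sketch of the response follows; `buildValidationResponse` is a hypothetical name, and the field names should be confirmed against Zoom's webhook documentation.

```javascript
const crypto = require('crypto');

// Hypothetical helper: returns the challenge response, or null for any other event
function buildValidationResponse(event, secretToken) {
    if (event.event !== 'endpoint.url_validation') return null;

    const { plainToken } = event.payload;
    return {
        plainToken,
        // HMAC-SHA256 of the plain token, keyed with the webhook secret token
        encryptedToken: crypto
            .createHmac('sha256', secretToken)
            .update(plainToken)
            .digest('hex')
    };
}
```

Call it after signature verification and before the empty `200` reply: if it returns an object, send that with `res.status(200).json(...)` and return.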

### Wait for Webhook (with Timeout)

```javascript
async function waitForRTMSWebhook(meetingUuid) {
    return new Promise((resolve, reject) => {
        const timeoutId = setTimeout(() => {
            pendingConnections.delete(meetingUuid);
            reject(new Error(
                `RTMS webhook not received within ${config.webhook_wait_timeout_ms}ms. ` +
                `Possible causes: ` +
                `(1) Meeting hasn't started, ` +
                `(2) RTMS not enabled for this meeting, ` +
                `(3) Webhook endpoint unreachable.`
            ));
        }, config.webhook_wait_timeout_ms);
        
        pendingConnections.set(meetingUuid, {
            resolve: (rtmsInfo) => {
                clearTimeout(timeoutId);
                resolve(rtmsInfo);
            },
            reject
        });
    });
}

// Usage (wrapped in an async function: CommonJS has no top-level await)
(async () => {
    try {
        console.log('[RTMS] Waiting for webhook...');
        const rtmsInfo = await waitForRTMSWebhook(MEETING_UUID);
        console.log('[RTMS] Webhook received, connecting...');
        await connectToRTMS(rtmsInfo);
    } catch (error) {
        console.error('[RTMS] ABORT:', error.message);
    }
})();
```

**If the wait times out:** ABORT. The WebSocket URLs only arrive in the webhook, so there is nothing to connect to.
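
The prerequisites also subscribe to `meeting.rtms_stopped`, which is the signal to close the sockets. One way to handle it is a per-meeting registry, which also ignores a repeated `meeting.rtms_started` (assuming the same event can be delivered more than once). `SessionRegistry` and `createConnection` are hypothetical names; the sketch only assumes a connection object with `connect()` and `cleanup()`, like the class in Step 6.

```javascript
// Hypothetical registry: at most one live connection per meeting UUID
class SessionRegistry {
    constructor(createConnection) {
        this.createConnection = createConnection;  // rtmsInfo -> { connect, cleanup }
        this.sessions = new Map();
    }

    // Call on meeting.rtms_started
    async start(rtmsInfo) {
        const id = rtmsInfo.meetingUuid;
        if (this.sessions.has(id)) return this.sessions.get(id);  // Duplicate event

        const connection = this.createConnection(rtmsInfo);
        // Register before awaiting so a concurrent duplicate sees this entry
        this.sessions.set(id, connection);

        try {
            await connection.connect();
        } catch (error) {
            // Free the slot so a later event can try again
            if (this.sessions.get(id) === connection) this.sessions.delete(id);
            throw error;
        }
        return connection;
    }

    // Call on meeting.rtms_stopped; returns false if the meeting was not tracked
    stop(meetingUuid) {
        const connection = this.sessions.get(meetingUuid);
        if (!connection) return false;

        this.sessions.delete(meetingUuid);
        connection.cleanup();
        return true;
    }
}
```

Usage: `new SessionRegistry((info) => new ResilientRTMSConnection(info, config))`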

## Step 3: Connect to Signaling WebSocket

### Connection with Retry

```javascript
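const WebSocket = require('ws');

// Shared by the retry loops in Steps 3, 4, and 6
const sleep = (ms) => new Promise((resolve) => setTimeout(resolve, ms));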

async function connectSignalingWithRetry(signalingUrl, sessionKey) {
    for (let attempt = 1; attempt <= config.connection_max_attempts; attempt++) {
        console.log(`[SIGNALING] Attempt ${attempt}/${config.connection_max_attempts}`);
        
        try {
            const ws = await connectSignalingSocket(signalingUrl, sessionKey);
            console.log('[SIGNALING] Connected successfully');
            return ws;
        } catch (error) {
            console.error(`[SIGNALING] Attempt ${attempt} failed:`, error.message);
            
            if (attempt < config.connection_max_attempts) {
                const delay = config.connection_retry_delay_ms;
                console.log(`[SIGNALING] Retrying in ${delay}ms...`);
                await sleep(delay);
            }
        }
    }
    
    throw new Error(
        `Failed to connect signaling WebSocket after ${config.connection_max_attempts} attempts`
    );
}

function connectSignalingSocket(signalingUrl, sessionKey) {
    return new Promise((resolve, reject) => {
        const ws = new WebSocket(signalingUrl);
        const timeoutId = setTimeout(() => {
            ws.close();
            reject(new Error('Signaling connection timeout'));
        }, config.connection_timeout_ms);
        
        ws.on('open', () => {
            console.log('[SIGNALING] WebSocket opened, sending handshake...');
            
            // Generate HMAC signature
            const timestamp = Date.now();
            const message = `${timestamp}:${sessionKey}`;
            const signature = crypto
                .createHmac('sha256', WEBHOOK_SECRET_TOKEN)
                .update(message)
                .digest('hex');
            
            // Send handshake
            ws.send(JSON.stringify({
                type: 'handshake',
                timestamp,
                signature
            }));
        });
        
        ws.on('message', (data) => {
            const msg = JSON.parse(data);
            
            if (msg.type === 'handshake_response') {
                clearTimeout(timeoutId);
                
                if (msg.status === 'success') {
                    console.log('[SIGNALING] Handshake successful');
                    resolve(ws);
                } else {
                    ws.close();
                    reject(new Error(`Handshake failed: ${msg.error}`));
                }
            }
        });
        
        ws.on('error', (error) => {
            clearTimeout(timeoutId);
            reject(error);
        });
        
        ws.on('close', (code, reason) => {
            clearTimeout(timeoutId);
            reject(new Error(`Connection closed: ${code} ${reason}`));
        });
    });
}
```

## Step 4: Connect to Media WebSocket

```javascript
async function connectMediaWithRetry(mediaUrl, signalingWs) {
    for (let attempt = 1; attempt <= config.connection_max_attempts; attempt++) {
        console.log(`[MEDIA] Attempt ${attempt}/${config.connection_max_attempts}`);
        
        try {
            const ws = await connectMediaSocket(mediaUrl);
            console.log('[MEDIA] Connected successfully');
            subscribeToStreams(ws);
            setupKeepAlive(ws);
            return ws;
        } catch (error) {
            console.error(`[MEDIA] Attempt ${attempt} failed:`, error.message);
            
            if (attempt < config.connection_max_attempts) {
                const delay = config.connection_retry_delay_ms;
                console.log(`[MEDIA] Retrying in ${delay}ms...`);
                await sleep(delay);
            }
        }
    }
    
    throw new Error(
        `Failed to connect media WebSocket after ${config.connection_max_attempts} attempts`
    );
}

function subscribeToStreams(mediaWs) {
    // Subscribe to all available streams
    mediaWs.send(JSON.stringify({
        type: 'subscribe',
        streams: ['audio', 'video', 'transcription', 'share', 'chat']
    }));
    
    console.log('[MEDIA] Subscribed to: audio, video, transcription, share, chat');
}
```
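
The signaling and media retry loops are identical apart from the function they call, so they can share one helper. This is a minimal sketch of the same constant-delay policy; `retryWithConstantDelay` and its parameters are hypothetical.

```javascript
// Hypothetical helper: runs `operation` up to maxAttempts times, waiting delayMs between tries
async function retryWithConstantDelay(label, operation, { maxAttempts, delayMs }) {
    let lastError;

    for (let attempt = 1; attempt <= maxAttempts; attempt++) {
        try {
            return await operation(attempt);
        } catch (error) {
            lastError = error;
            console.error(`[${label}] Attempt ${attempt}/${maxAttempts} failed:`, error.message);

            // No wait after the final attempt
            if (attempt < maxAttempts) {
                await new Promise((resolve) => setTimeout(resolve, delayMs));
            }
        }
    }

    throw new Error(`${label} failed after ${maxAttempts} attempts`, { cause: lastError });
}
```

Pass `config.connection_max_attempts` as `maxAttempts` and `config.connection_retry_delay_ms` as `delayMs`. Keeping the last failure in `cause` preserves the reason the final attempt failed.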

## Step 5: Keep-Alive Management

```javascript
function setupKeepAlive(ws) {
    let lastPongReceived = Date.now();
    let keepAliveInterval;
    let timeoutCheck;
    
    // Send ping periodically
    keepAliveInterval = setInterval(() => {
        if (ws.readyState === WebSocket.OPEN) {
            ws.ping();
            console.log('[KEEPALIVE] Ping sent');
        }
    }, config.keepalive_interval_ms);
    
    // Check for pong timeout
    timeoutCheck = setInterval(() => {
        const timeSinceLastPong = Date.now() - lastPongReceived;
        
        if (timeSinceLastPong > config.keepalive_timeout_ms) {
            console.error('[KEEPALIVE] Pong timeout, closing connection');
            clearInterval(keepAliveInterval);
            clearInterval(timeoutCheck);
            ws.close(1000, 'Keep-alive timeout');
        }
    }, 1000);
    
    ws.on('pong', () => {
        lastPongReceived = Date.now();
        console.log('[KEEPALIVE] Pong received');
    });
    
    ws.on('close', () => {
        clearInterval(keepAliveInterval);
        clearInterval(timeoutCheck);
    });
}
```
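
The interval and timeout together decide how many pings get a chance to be answered before the socket is closed. After a pong, the k-th ping goes out roughly `k * interval` later, and it only helps if that falls strictly inside the timeout. The sketch below assumes a steady round-trip time and ignores the 1s check granularity; `pingsBeforeTimeout` is a hypothetical helper.

```javascript
// Hypothetical helper: counts k >= 1 with k * intervalMs < timeoutMs
function pingsBeforeTimeout(intervalMs, timeoutMs) {
    return Math.max(Math.ceil(timeoutMs / intervalMs) - 1, 0);
}

console.log(pingsBeforeTimeout(5000, 15000));   // 2: defaults tolerate one lost pong
console.log(pingsBeforeTimeout(15000, 15000));  // 0: can close a healthy connection
console.log(pingsBeforeTimeout(15000, 45000));  // 2: same margin as the defaults
```

Keeping the timeout at about three times the interval preserves the default margin when you change either value.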

## Step 6: Mid-Stream Reconnection

```javascript
class ResilientRTMSConnection {
    constructor(rtmsInfo, config) {
        this.rtmsInfo = rtmsInfo;
        this.config = config;
        this.reconnectionAttempt = 0;
        this.signalingWs = null;
        this.mediaWs = null;
    }
    
    async connect() {
        try {
            this.signalingWs = await connectSignalingWithRetry(
                this.rtmsInfo.signalingUrl,
                this.rtmsInfo.sessionKey
            );
            
            this.mediaWs = await connectMediaWithRetry(
                this.rtmsInfo.mediaUrl,
                this.signalingWs
            );
            
            this.setupReconnectionHandlers();
            
        } catch (error) {
            console.error('[RTMS] Initial connection failed:', error);
            throw error;
        }
    }
    
    setupReconnectionHandlers() {
        const handleDisconnection = (wsType) => async (code, reason) => {
            console.error(`[${wsType}] Disconnected: ${code} ${reason}`);
            
            this.reconnectionAttempt++;
            
            if (this.reconnectionAttempt > this.config.reconnect_max_attempts) {
                console.error(
                    `[RECONNECT] Giving up after ${this.reconnectionAttempt} attempts`
                );
                this.cleanup();
                return;
            }
            
            // Exponential backoff: 2s, 4s, 8s...
            const delay = this.config.reconnect_base_delay_ms 
                          * Math.pow(2, this.reconnectionAttempt - 1);
            
            console.log(
                `[RECONNECT] Attempt ${this.reconnectionAttempt}/` +
                `${this.config.reconnect_max_attempts} in ${delay}ms...`
            );
            
            await sleep(delay);
            
            try {
                await this.connect();
                console.log('[RECONNECT] Successfully reconnected');
                this.reconnectionAttempt = 0;  // Reset counter
            } catch (error) {
                console.error('[RECONNECT] Failed:', error.message);
                // Handler will be called again if connection fails
            }
        };
        
        this.signalingWs.on('close', handleDisconnection('SIGNALING'));
        this.mediaWs.on('close', handleDisconnection('MEDIA'));
        
        this.signalingWs.on('error', (error) => {
            console.error('[SIGNALING] Error:', error.message);
        });
        
        this.mediaWs.on('error', (error) => {
            console.error('[MEDIA] Error:', error.message);
        });
    }
    
    cleanup() {
        if (this.signalingWs) this.signalingWs.close();
        if (this.mediaWs) this.mediaWs.close();
    }
}
```

### Customizing Reconnection Behavior

```javascript
// Example: Capped exponential backoff (max 30s)
const delay = Math.min(
    config.reconnect_base_delay_ms * Math.pow(2, reconnectionAttempt - 1),
    30000  // Cap at 30s
);

// Example: Linear backoff instead of exponential
const delay = config.reconnect_base_delay_ms * reconnectionAttempt;

// Example: Jittered backoff (avoid thundering herd)
const baseDelay = config.reconnect_base_delay_ms * Math.pow(2, reconnectionAttempt - 1);
const jitter = Math.random() * 1000;  // Random 0-1000ms
const delay = baseDelay + jitter;
```
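
The cap and the jitter can be combined. This sketch reuses the 30s cap and 1000ms jitter from the snippets above; `backoffDelay` and its option names are hypothetical.

```javascript
// Hypothetical helper: capped exponential backoff plus additive jitter (attempt starts at 1)
function backoffDelay(
    attempt,
    { baseMs = 2000, capMs = 30000, jitterMs = 1000, random = Math.random } = {}
) {
    const exponential = baseMs * Math.pow(2, attempt - 1);
    // Add jitter after capping so clients that hit the cap still spread out
    return Math.min(exponential, capMs) + random() * jitterMs;
}

// With jitter disabled, the schedule is deterministic
const schedule = [1, 2, 3, 4, 5].map((n) => backoffDelay(n, { jitterMs: 0 }));
console.log(schedule);  // [ 2000, 4000, 8000, 16000, 30000 ]
```

Applying jitter before the cap would clamp every late attempt to exactly 30s and bring the thundering herd back.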

## Complete Resilient Bot Example

```javascript
const config = loadConfig();

async function main() {
    try {
        // 1. Optional: Trigger RTMS via REST API
        console.log('[RTMS] Triggering RTMS start...');
        await triggerRTMSStart(MEETING_ID);
        
        // 2. Wait for webhook
        console.log('[RTMS] Waiting for meeting.rtms_started webhook...');
        const rtmsInfo = await waitForRTMSWebhook(MEETING_UUID);
        
        // 3. Connect with resilience
        const rtms = new ResilientRTMSConnection(rtmsInfo, config);
        await rtms.connect();
        
        console.log('[RTMS] Bot is running, processing streams...');
        
        // 4. Process media data
        rtms.mediaWs.on('message', (data) => {
            const frame = parseMediaFrame(data);
            processMediaFrame(frame);
        });
        
        // 5. Handle graceful shutdown
        process.on('SIGINT', () => {
            console.log('[RTMS] Shutting down...');
            rtms.cleanup();
            process.exit(0);
        });
        
    } catch (error) {
        console.error('[RTMS] ABORT:', error.message);
        process.exit(1);
    }
}

main();
```
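
`parseMediaFrame()` and `processMediaFrame()` are left to the application. A minimal sketch follows, where each message is JSON with a `type` field and a `data` field.

```javascript
// Messages look like { type: 'audio' | 'transcript' | 'chat' | ..., data: ... }
function parseMediaFrame(data) {
    try {
        const frame = JSON.parse(data.toString());
        return frame && typeof frame.type === 'string' ? frame : null;
    } catch (error) {
        return null;  // Malformed input must not crash the message listener
    }
}

// Hypothetical handlers, keyed by message type; add audio and video as needed
const frameHandlers = new Map([
    ['transcript', (data) => console.log('[TRANSCRIPT]', data.text)],
    ['chat', (data) => console.log('[CHAT]', data.message)]
]);

// Returns true if a handler ran, false if the frame was dropped
function processMediaFrame(frame) {
    const handler = frame && frameHandlers.get(frame.type);
    if (!handler) return false;

    handler(frame.data);
    return true;
}
```

Handlers run on the socket's event loop, so hand heavy audio or video work to a queue or worker; blocking here also delays keep-alive handling.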

## Comparison: RTMS Bot vs Meeting SDK Bot

| Aspect | RTMS Bot | Meeting SDK Bot |
|--------|----------|-----------------|
| **Visibility** | Invisible (read-only service) | Visible participant |
| **Authentication** | REST API trigger + webhook | JWT + OBF token |
| **Join Dependency** | No dependency on participants | Owner must be present |
| **Join Retry Logic** | Not needed (webhook-based); WebSocket reconnects still apply | Required (owner presence) |
| **Media Access** | Audio/video/text/share/chat via WebSocket | Raw audio/video/share via SDK |
| **Recording Control** | None (read-only) | Full (local, cloud, raw) |
| **Interaction** | Cannot interact | Can send chat, reactions |
| **Resource Usage** | Lower (WebSocket only) | Higher (full SDK) |
| **Use Case** | Passive transcription, analytics | Interactive bots, recording, moderation |

**Choose RTMS Bot when:**
- You only need to observe/transcribe
- You want minimal resource usage
- You prefer invisible operation
- You're processing external meetings (with permission)

**Choose Meeting SDK Bot when:**
- You need to interact with the meeting (chat, reactions)
- You need local recording control
- You want to be visible in the participant list
- You're processing your own meetings

## Troubleshooting

### Webhook Never Arrives

**Symptom:** `waitForRTMSWebhook()` times out

**Solution:**
1. Verify the webhook endpoint is HTTPS and publicly accessible
2. Check Event Subscriptions in Zoom Marketplace: `meeting.rtms_started` must be enabled
3. Verify RTMS was actually started (check the Zoom client or REST API response)
4. Increase `webhook_wait_timeout_ms` if the meeting starts later than expected
5. Test reachability with `curl -X POST YOUR_WEBHOOK_URL` (this request is unsigned, so a rejection from your handler still shows the endpoint is reachable)
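
To exercise signature verification as well, send a request signed the same way `verifyWebhookSignature()` checks it. This is a minimal sketch: `buildSignedWebhook` is a hypothetical helper, and `test.ping` is a made-up event name chosen so the handler does not try to connect.

```javascript
const crypto = require('crypto');

// Hypothetical helper: builds headers and body that pass the Step 2 signature check
function buildSignedWebhook(event, secretToken, timestamp = Math.floor(Date.now() / 1000)) {
    const body = JSON.stringify(event);
    const digest = crypto
        .createHmac('sha256', secretToken)
        .update(`v0:${timestamp}:${body}`)
        .digest('hex');

    return {
        headers: {
            'content-type': 'application/json',
            'x-zm-request-timestamp': String(timestamp),
            'x-zm-signature': `v0=${digest}`
        },
        body
    };
}
```

Usage (Node.js 18+): `fetch(YOUR_WEBHOOK_URL, { method: 'POST', ...buildSignedWebhook({ event: 'test.ping' }, WEBHOOK_SECRET_TOKEN) })`. A `403` here points to a secret token mismatch rather than a network problem.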

### Signaling Handshake Fails

**Symptom:** Connection closes immediately after handshake

**Solution:**
1. Verify that HMAC signature generation matches the Zoom docs
2. Check that the timestamp is current (not stale)
3. Verify that `WEBHOOK_SECRET_TOKEN` matches the Zoom Marketplace config
4. Check that the signaling URL hasn't expired (short TTL)
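
The first two checks are easier when signing is separated from the socket code, because a fixed timestamp gives a repeatable signature to compare. This sketch copies the `timestamp:sessionKey` message format from Step 3, which is the part to confirm against the Zoom docs. Both function names are hypothetical.

```javascript
const crypto = require('crypto');

// Hypothetical helper: same inputs always produce the same handshake message.
// The signed string mirrors Step 3; verify it against the RTMS docs.
function buildHandshake(sessionKey, secret, timestamp = Date.now()) {
    const signature = crypto
        .createHmac('sha256', secret)
        .update(`${timestamp}:${sessionKey}`)
        .digest('hex');

    return { type: 'handshake', timestamp, signature };
}

// Hypothetical check: the caller chooses the tolerance.
// Math.abs catches clocks that run fast as well as slow.
function isTimestampFresh(timestampMs, referenceMs, toleranceMs) {
    return Math.abs(referenceMs - timestampMs) <= toleranceMs;
}
```

Use a trusted clock for `referenceMs`; comparing the host clock with itself will not reveal drift.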

### Keep-Alive Timeout

**Symptom:** Connection closes with "Keep-alive timeout"

**Solution:**
1. Network congestion: increase `keepalive_timeout_ms`
2. Server overloaded: increase `keepalive_interval_ms`, keeping it below `keepalive_timeout_ms`
3. Verify that the ping/pong implementation is correct
4. Check that a firewall or proxy is not blocking WebSocket pings

### Frequent Reconnections

**Symptom:** Bot reconnects multiple times, then gives up

**Solution:**
1. Increase `reconnect_max_attempts` (e.g., 5 instead of 3)
2. Increase `reconnect_base_delay_ms` if network is slow
3. Monitor server resources (CPU/memory/network)
4. Check for rate limiting (too many connection attempts)
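
To size the first two settings, compare the total backoff time with the outages you expect. The delays form a geometric series, so they sum to `base * (2^attempts - 1)`. `totalBackoffMs` is a hypothetical helper; it counts only the backoff waits, not the time spent inside each `connect()` call and its own retries.

```javascript
// Hypothetical helper: sum of base * 2^(n-1) for n = 1..maxAttempts (uncapped, no jitter)
function totalBackoffMs(baseDelayMs, maxAttempts) {
    return baseDelayMs * (Math.pow(2, maxAttempts) - 1);
}

console.log(totalBackoffMs(2000, 3));  // 14000: 2s + 4s + 8s (defaults)
console.log(totalBackoffMs(2000, 5));  // 62000: 2s + 4s + 8s + 16s + 32s
```

Each extra attempt slightly more than doubles the window, while raising the base delay scales it linearly.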

## Resources

- **RTMS Docs**: https://developers.zoom.us/docs/rtms/
- **RTMS WebSocket Guide**: https://developers.zoom.us/docs/api/websockets/
- **RTMS SDK**: https://github.com/zoom/rtms
- **Webhook Reference**: [../references/webhooks.md](../references/webhooks.md)
- **Connection Architecture**: [../concepts/connection-architecture.md](../concepts/connection-architecture.md)
- **Meeting SDK Bot Alternative**: [Meeting SDK Bot (Linux)](../../meeting-sdk/linux/meeting-sdk-bot.md)
