# SDK Quickstart

The official `@zoom/rtms` SDK is the fastest way to receive RTMS media: it manages the WebSocket connections for you.

## Installation

```bash
# Requires Node.js 20.3.0+ (24 LTS recommended)
npm install @zoom/rtms express
```

## Environment Setup

```bash
# .env
ZM_RTMS_CLIENT=your_client_id
ZM_RTMS_SECRET=your_client_secret
```
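
Node.js does not read `.env` on its own, so load it with `node --env-file=.env` (Node.js 20.6.0+) or a loader such as `dotenv`. A minimal sketch of a startup check that fails fast when credentials are missing; `requireEnv` and `sampleEnv` are hypothetical names, not part of the SDK:

```javascript
// Hypothetical helper: returns the named variables, or throws listing the missing ones
function requireEnv(names, env = process.env) {
  const missing = names.filter((name) => !env[name]);
  if (missing.length > 0) {
    throw new Error(`Missing environment variables: ${missing.join(", ")}`);
  }
  return Object.fromEntries(names.map((name) => [name, env[name]]));
}

// Stand-in environment for illustration; omit the second argument in a real app
const sampleEnv = { ZM_RTMS_CLIENT: "id", ZM_RTMS_SECRET: "secret" };
const credentials = requireEnv(["ZM_RTMS_CLIENT", "ZM_RTMS_SECRET"], sampleEnv);
console.log(Object.keys(credentials));
```

Checking at startup surfaces a missing secret immediately instead of on the first join attempt.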

## Multi-Product Support

`client.join(payload)` accepts payloads containing either `meeting_uuid` (meetings and webinars) or `session_id` (Video SDK). Only the webhook event names differ between products; the rest of the protocol is identical.

```javascript
// These constants cover all RTMS products
const RTMS_EVENTS = ["meeting.rtms_started", "webinar.rtms_started", "session.rtms_started"];
const RTMS_STOP_EVENTS = ["meeting.rtms_stopped", "webinar.rtms_stopped", "session.rtms_stopped"];
```
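
If your app logs or stores sessions per product, it can help to normalize each webhook into one shape. A minimal sketch; `describeEvent` and its output fields are hypothetical:

```javascript
const RTMS_EVENTS = ["meeting.rtms_started", "webinar.rtms_started", "session.rtms_started"];
const RTMS_STOP_EVENTS = ["meeting.rtms_stopped", "webinar.rtms_stopped", "session.rtms_stopped"];

// Hypothetical helper: returns null for events unrelated to RTMS
function describeEvent({ event, payload }) {
  let action;
  if (RTMS_EVENTS.includes(event)) action = "start";
  else if (RTMS_STOP_EVENTS.includes(event)) action = "stop";
  else return null;

  return {
    action,
    product: event.split(".")[0], // "meeting", "webinar", or "session"
    streamId: payload?.rtms_stream_id,
  };
}

// Sample payload with placeholder values
console.log(describeEvent({
  event: "session.rtms_started",
  payload: { rtms_stream_id: "stream-1" },
}));
```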

## Minimal Example

```javascript
import rtms from "@zoom/rtms";

const RTMS_EVENTS = ["meeting.rtms_started", "webinar.rtms_started", "session.rtms_started"];

// Handle webhook events - SDK starts webhook server automatically
rtms.onWebhookEvent(({ event, payload }) => {
  if (!RTMS_EVENTS.includes(event)) return;

  const client = new rtms.Client();

  client.onTranscriptData((data, timestamp, metadata) => {
    const text = data.toString('utf8');
    console.log(`${metadata.userName}: ${text}`);
  });

  // SDK handles all WebSocket complexity
  // Accepts both meeting_uuid and session_id transparently
  client.join(payload);
});
```

## Complete Example with All Media Types

```javascript
import rtms from "@zoom/rtms";
import fs from 'fs';

const RTMS_EVENTS = ["meeting.rtms_started", "webinar.rtms_started", "session.rtms_started"];
const RTMS_STOP_EVENTS = ["meeting.rtms_stopped", "webinar.rtms_stopped", "session.rtms_stopped"];

const clients = new Map();

rtms.onWebhookEvent(({ event, payload }) => {
  const streamId = payload?.rtms_stream_id;

  // Handle session end (meetings, webinars, and Video SDK)
  if (RTMS_STOP_EVENTS.includes(event)) {
    const client = clients.get(streamId);
    if (client) {
      client.leave();
      clients.delete(streamId);
    }
    return;
  }

  if (!RTMS_EVENTS.includes(event)) return;

  // Prevent duplicate connections
  if (clients.has(streamId)) {
    console.log('Already connected to this stream');
    return;
  }

  const client = new rtms.Client();
  clients.set(streamId, client);

  // Join confirmation
  client.onJoinConfirm((reason) => {
    console.log(`Joined meeting: ${reason}`);
  });

  // Audio data
  client.onAudioData((buffer, timestamp, metadata) => {
    console.log(`Audio from ${metadata.userName}: ${buffer.length} bytes`);
    // Save to file, send to transcription service, etc.
  });

  // Video data
  client.onVideoData((buffer, timestamp, trackId, metadata) => {
    console.log(`Video from ${metadata.userName}: ${buffer.length} bytes`);
    // H.264 NAL units or JPG/PNG frames
  });

  // Transcript (real-time speech-to-text from Zoom)
  client.onTranscriptData((buffer, timestamp, metadata) => {
    const text = buffer.toString('utf8');
    console.log(`[${metadata.userName}]: ${text}`);
  });

  // Chat messages
  client.onChatData((buffer, timestamp, metadata) => {
    const text = buffer.toString('utf8');
    console.log(`[Chat] ${metadata.userName}: ${text}`);
  });

  // Screen share
  client.onShareData((buffer, timestamp, metadata) => {
    console.log(`Screen share from ${metadata.userName}: ${buffer.length} bytes`);
  });

  // Participant events
  client.onParticipantEvent((event, timestamp, participants) => {
    participants.forEach(p => {
      console.log(`Participant ${event}: ${p.userName}`);
    });
  });

  // Active speaker changed
  client.onActiveSpeakerEvent((timestamp, userId, userName) => {
    console.log(`Active speaker: ${userName}`);
  });

  // Screen sharing started/stopped
  client.onSharingEvent((event, timestamp, userId, userName) => {
    console.log(`Sharing ${event}: ${userName}`);
  });

  // Session ended
  client.onLeave((reason) => {
    console.log(`Left meeting: ${reason}`);
    clients.delete(streamId);
  });

  // Join the meeting
  client.join(payload);
});
```
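
The audio handler above only logs chunk sizes. One way to keep the audio is to group chunks by participant and join them when the session ends. A minimal sketch, assuming the `L16` (PCM) codec, where chunks can be concatenated directly, and assuming `metadata.userId` is absent on a mixed stream; `createAudioCollector` is a hypothetical helper:

```javascript
// Hypothetical helper: buffers PCM audio in memory, keyed by participant
function createAudioCollector() {
  const chunksByUser = new Map();

  return {
    // Same argument order as the onAudioData callback in this guide
    onAudioData(buffer, timestamp, metadata) {
      const key = metadata.userId ?? "mixed"; // Assumption: no userId on a mixed stream
      if (!chunksByUser.has(key)) chunksByUser.set(key, []);
      // Copy the bytes in case the caller reuses the underlying memory
      chunksByUser.get(key).push(Buffer.from(buffer));
    },

    // Returns one Buffer per participant and clears the stored chunks
    flush() {
      const result = new Map();
      for (const [key, chunks] of chunksByUser) result.set(key, Buffer.concat(chunks));
      chunksByUser.clear();
      return result;
    },
  };
}

// Placeholder chunks standing in for real audio
const collector = createAudioCollector();
collector.onAudioData(Buffer.from([1, 2]), 0, { userId: 7 });
collector.onAudioData(Buffer.from([3, 4]), 20, { userId: 7 });
console.log(collector.flush().get(7).length); // 4
```

Register it with `client.onAudioData(collector.onAudioData)` and call `flush()` from `onLeave`. For long sessions, stream to disk instead of holding everything in memory. OPUS packets need a container format and cannot simply be concatenated into a playable file.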

## Configuring Audio Parameters

```javascript
import rtms from "@zoom/rtms";

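const RTMS_EVENTS = ["meeting.rtms_started", "webinar.rtms_started", "session.rtms_started"];

rtms.onWebhookEvent(({ event, payload }) => {
  if (!RTMS_EVENTS.includes(event)) return;

  const client = new rtms.Client();

  // Set audio parameters before joining
  client.setAudioParams({
    contentType: 2,    // RAW_AUDIO
    codec: 4,          // OPUS (default)
    sampleRate: 3,     // 48kHz
    channel: 2,        // Stereo (only with OPUS)
    dataOpt: 2,        // AUDIO_MULTI_STREAMS (per-participant)
    duration: 20,      // 20ms chunks
    frameSize: 960     // Samples per frame (48kHz x 20ms)
  });

  client.join(payload);
});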
```

### Audio Parameter Options

| Parameter | Options |
|-----------|---------|
| `contentType` | 1=RTP, 2=RAW_AUDIO |
| `codec` | 1=L16 (PCM), 2=G.711, 3=G.722, 4=OPUS |
| `sampleRate` | 0=8kHz, 1=16kHz, 2=32kHz, 3=48kHz |
| `channel` | 1=Mono, 2=Stereo (OPUS only) |
| `dataOpt` | 1=Mixed stream, 2=Multi-streams (per participant) |
| `duration` | Chunk size in ms (multiple of 20, max 1000) |
| `frameSize` | Samples per frame (e.g. 960 for 48kHz at 20ms) |
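
The example value `frameSize: 960` matches 48,000 samples per second times 20 ms. A minimal sketch that derives it and enforces the constraints in this table; `buildAudioParams` is a hypothetical helper, not an SDK function:

```javascript
// Index = sampleRate enum value from the table above
const SAMPLE_RATES_HZ = [8000, 16000, 32000, 48000];
const CODEC_OPUS = 4;
const CHANNEL_STEREO = 2;

// Hypothetical helper: validates options and fills in frameSize
function buildAudioParams({ codec, sampleRate, channel, dataOpt, duration }) {
  const hz = SAMPLE_RATES_HZ[sampleRate];
  if (hz === undefined) throw new Error(`Unknown sampleRate: ${sampleRate}`);
  if (duration <= 0 || duration > 1000 || duration % 20 !== 0) {
    throw new Error("duration must be a multiple of 20, up to 1000 ms");
  }
  if (channel === CHANNEL_STEREO && codec !== CODEC_OPUS) {
    throw new Error("Stereo requires OPUS");
  }

  return {
    contentType: 2, // RAW_AUDIO
    codec, sampleRate, channel, dataOpt, duration,
    // Samples per frame
    frameSize: (hz * duration) / 1000,
  };
}

const audioParams = buildAudioParams({ codec: 4, sampleRate: 3, channel: 2, dataOpt: 2, duration: 20 });
console.log(audioParams.frameSize); // 960
```

Pass the result to `client.setAudioParams(audioParams)` so that `frameSize` stays consistent when you change `sampleRate` or `duration`.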

## Configuring Video Parameters

```javascript
// `client` is an rtms.Client; call this before setAudioParams() and join()
client.setVideoParams({
  contentType: 3,    // RAW_VIDEO
  codec: 7,          // H.264
  resolution: 2,     // HD (720p)
  fps: 25,
  dataOpt: 3         // Single active speaker
});
```

### Video Parameter Options

| Parameter | Options |
|-----------|---------|
| `contentType` | 3=RAW_VIDEO |
| `codec` | 5=JPG, 6=PNG, 7=H.264 |
| `resolution` | 1=SD (480p), 2=HD (720p), 3=FHD (1080p), 4=QHD (1440p) |
| `fps` | 1-30 (JPG/PNG max 5, H.264 max 30) |
| `dataOpt` | 3=Single active speaker |
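
The frame rate limit depends on the codec, so a value that is valid for H.264 may be too high for JPG or PNG. A minimal sketch that clamps `fps` to the limits in this table; `buildVideoParams` and its defaults are hypothetical, and clamping (rather than throwing) is a design choice made here:

```javascript
// Maximum fps per codec enum: 5=JPG, 6=PNG, 7=H.264
const MAX_FPS_BY_CODEC = { 5: 5, 6: 5, 7: 30 };

// Hypothetical helper: defaults mirror the H.264 example above
function buildVideoParams({ codec = 7, resolution = 2, fps = 25 } = {}) {
  const maxFps = MAX_FPS_BY_CODEC[codec];
  if (maxFps === undefined) throw new Error(`Unknown video codec: ${codec}`);

  return {
    contentType: 3, // RAW_VIDEO
    codec,
    resolution,
    fps: Math.min(Math.max(fps, 1), maxFps), // Keep fps within 1..maxFps
    dataOpt: 3,     // Single active speaker
  };
}

console.log(buildVideoParams({ codec: 5, fps: 25 }).fps); // 5
```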

## With Express Webhook Handler

```javascript
import rtms from "@zoom/rtms";
import express from "express";

const app = express();
app.use(express.json());

const RTMS_EVENTS = ["meeting.rtms_started", "webinar.rtms_started", "session.rtms_started"];

// Use SDK's webhook handler
app.post('/webhook', rtms.createWebhookHandler(({ event, payload }) => {
  if (!RTMS_EVENTS.includes(event)) return;
  
  const client = new rtms.Client();
  
  client.onTranscriptData((data, timestamp, metadata) => {
    console.log(`${metadata.userName}: ${data.toString('utf8')}`);
  });
  
  client.join(payload);
}, '/webhook'));

app.listen(3000, () => {
  console.log('Server running on port 3000');
});
```

## Class-Based Approach (Multiple Connections)

For applications needing multiple concurrent connections:

```javascript
import rtms from "@zoom/rtms";

// Initialize SDK once
rtms.Client.initialize();

// Create multiple clients
const client1 = new rtms.Client();
const client2 = new rtms.Client();

client1.onTranscriptData((data, ts, meta) => {
  console.log(`[Meeting 1] ${meta.userName}: ${data.toString('utf8')}`);
});

client2.onTranscriptData((data, ts, meta) => {
  console.log(`[Meeting 2] ${meta.userName}: ${data.toString('utf8')}`);
});

// Join different meetings
// meeting1Payload and meeting2Payload are the `payload` objects from each rtms_started webhook
client1.join(meeting1Payload);
client2.join(meeting2Payload);
```
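
Beyond two meetings, a loop avoids repeating the handler setup. A minimal sketch in which the client constructor is passed in, so the wiring can be exercised without a live meeting; `joinAll`, `label`, `createClient`, and `log` are hypothetical names:

```javascript
// Hypothetical helper: creates one client per session, keyed by rtms_stream_id
function joinAll(sessions, createClient, log = console.log) {
  const clients = new Map();

  for (const { label, payload } of sessions) {
    const client = createClient();

    // Register handlers before joining
    client.onTranscriptData((data, ts, meta) => {
      log(`[${label}] ${meta.userName}: ${data.toString("utf8")}`);
    });

    clients.set(payload.rtms_stream_id, client);
    client.join(payload);
  }

  return clients;
}
```

With the SDK, call it as `joinAll(sessions, () => new rtms.Client())`, where each entry in `sessions` is `{ label, payload }`.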

## Error Handling

```javascript
client.onJoinConfirm((reason) => {
  if (reason !== 0) {
    console.error(`Join failed with reason: ${reason}`);
    // Handle error
  }
});

client.onLeave((reason) => {
  console.log(`Left meeting with reason: ${reason}`);
  
  // Cleanup
  clients.delete(streamId);
  
  // Optionally reconnect
  if (reason === /* unexpected disconnect */) {
    setTimeout(() => reconnect(), 2000);
  }
});
```
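
A fixed 2-second delay can retry indefinitely if the disconnect keeps recurring. One alternative is capped exponential backoff with an attempt limit. A minimal sketch; `createReconnector`, its options, and the default limits are assumptions, not SDK behavior:

```javascript
// Hypothetical helper: doubles the delay on each attempt, up to maxMs
function createReconnector(reconnect, {
  baseMs = 2000,         // Assumed first delay
  maxMs = 30000,         // Assumed upper bound on the delay
  maxAttempts = 5,       // Assumed retry limit
  schedule = setTimeout, // Injectable for testing
} = {}) {
  let attempts = 0;

  return {
    // Schedules one retry; returns false once the limit is reached
    retry() {
      if (attempts >= maxAttempts) return false;
      const delay = Math.min(baseMs * 2 ** attempts, maxMs);
      attempts += 1;
      schedule(reconnect, delay);
      return true;
    },

    // Call after a successful join so the next outage starts from baseMs
    reset() {
      attempts = 0;
    },
  };
}

// Record the delays instead of waiting for them
const delays = [];
const reconnector = createReconnector(() => {}, { schedule: (fn, ms) => delays.push(ms) });
while (reconnector.retry()) {}
console.log(delays); // [ 2000, 4000, 8000, 16000, 30000 ]
```

Call `retry()` from `onLeave` on an unexpected disconnect and `reset()` from `onJoinConfirm` when `reason` is 0.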

## Python SDK

```python
import rtms
from dotenv import load_dotenv

load_dotenv()

RTMS_EVENTS = ['meeting.rtms_started', 'webinar.rtms_started', 'session.rtms_started']
RTMS_STOP_EVENTS = ['meeting.rtms_stopped', 'webinar.rtms_stopped', 'session.rtms_stopped']

clients = {}

@rtms.onWebhookEvent
def handle_webhook(webhook):
    event = webhook.get('event')
    payload = webhook.get('payload', {})
    stream_id = payload.get('rtms_stream_id')

    if event in RTMS_STOP_EVENTS:
        if stream_id in clients:
            clients[stream_id].leave()
            del clients[stream_id]
        return

    if event not in RTMS_EVENTS:
        return

    client = rtms.Client()
    clients[stream_id] = client

    @client.onTranscriptData
    def on_transcript(data, size, timestamp, metadata):
        text = data.decode('utf-8')
        print(f'[{metadata.userName}]: {text}')

    @client.onJoinConfirm
    def on_join(reason):
        print(f'Joined: {reason}')

    @client.onLeave
    def on_leave(reason):
        print(f'Left: {reason}')

    # SDK accepts both meeting_uuid and session_id transparently
    client.join(payload)

# Main loop
if __name__ == '__main__':
    print('Webhook server running...')
    rtms.run()
```

## Environment Variables Reference

```bash
# Required
ZM_RTMS_CLIENT=your_client_id
ZM_RTMS_SECRET=your_client_secret

# Optional
ZM_RTMS_PORT=8080               # Webhook server port
ZM_RTMS_PATH=/webhook           # Webhook endpoint path

# Logging
ZM_RTMS_LOG_LEVEL=info          # error, warn, info, debug, trace
ZM_RTMS_LOG_FORMAT=progressive  # progressive or json
ZM_RTMS_LOG_ENABLED=true
```

## Common Issues

| Issue | Solution |
|-------|----------|
| Segmentation fault | Upgrade to Node.js 20.3.0+ (24 LTS recommended) |
| Audio metadata missing `userId` | With a mixed stream (`dataOpt: 1`), use `onActiveSpeakerEvent` to identify the speaker |
| Video params ignored | Call `setVideoParams` **before** `setAudioParams` |

## Next Steps

- **[Manual WebSocket](manual-websocket.md)** - Full protocol control without SDK
- **[AI Integration](ai-integration.md)** - Transcription and analysis patterns
- **[Media Types](../references/media-types.md)** - All configuration options
