# RTMS - Connection

WebSocket protocol details for RTMS: handshake, message types, heartbeats, reconnection, and shutdown.

## Connection Flow

```
1. Receive meeting.rtms_started, webinar.rtms_started, or session.rtms_started webhook
           ↓
2. Extract server_urls, stream_id, and meeting_uuid or session_id
           ↓
3. Generate signature (HMAC-SHA256) using meeting_uuid or session_id
           ↓
4. Connect to signaling WebSocket
           ↓
5. Send handshake request (msg_type 1)
           ↓
6. Receive handshake response (msg_type 2) with media server URL
           ↓
7. Connect to media WebSocket(s)
           ↓
8. Send media handshake (msg_type 3)
           ↓
9. Receive media handshake response (msg_type 4)
           ↓
10. Send ready to receive (msg_type 7)
           ↓
11. Receive media data (msg_type 14-18)
           ↓
12. Respond to heartbeats (msg_type 12 → 13)
           ↓
13. Optionally react to PARTICIPANT_VIDEO_ON/OFF, send VIDEO_SUBSCRIPTION_REQ, or gracefully terminate with STREAM_CLOSE_REQ
```
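
Steps 1 and 2 can be sketched as a small parser. This is a minimal sketch, assuming the webhook body has the shape `{ event, payload }` with the RTMS fields directly on `payload`; `extractConnectionParams` is a hypothetical helper name.

```javascript
// Matches the start event for all three products
const RTMS_STARTED = /^(meeting|webinar|session)\.rtms_started$/;

// Hypothetical helper. Assumption: body is { event, payload }
function extractConnectionParams(body) {
  if (!RTMS_STARTED.test(body.event)) return null; // Not an RTMS start event

  const { server_urls, rtms_stream_id, meeting_uuid, session_id } = body.payload;
  // meeting_uuid for meetings/webinars, session_id for Video SDK
  const idValue = meeting_uuid || session_id;

  if (!server_urls || !rtms_stream_id || !idValue) {
    throw new Error(`Incomplete ${body.event} payload`);
  }
  return { serverUrl: server_urls, streamId: rtms_stream_id, idValue };
}
```

Failing early on a missing field is easier to debug than a handshake rejected because the signature was computed over `undefined`.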

## Signature Generation

```javascript
const crypto = require('crypto');

// For meetings and webinars: use meeting_uuid
// For Video SDK: use session_id
// Webinars still use meeting_uuid (NOT webinar_uuid)
function generateSignature(clientId, idValue, streamId, clientSecret) {
  const message = `${clientId},${idValue},${streamId}`;
  return crypto.createHmac('sha256', clientSecret).update(message).digest('hex');
}

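// `payload` is the rtms_started webhook payload from any product
const idValue = payload.meeting_uuid || payload.session_id;
const signature = generateSignature(
  process.env.ZOOM_CLIENT_ID,
  idValue,
  payload.rtms_stream_id,
  process.env.ZOOM_CLIENT_SECRET
);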
```

## Signaling Message Types

| msg_type | Name | Direction | Description |
|----------|------|-----------|-------------|
| 1 | Handshake Request | Client → Server | Initiate connection |
| 2 | Handshake Response | Server → Client | Returns media server URL |
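| 3 | Media Handshake Request | Client → Server | Request specific media types (sent on the media socket) |
| 4 | Media Handshake Response | Server → Client | Confirms media subscription (received on the media socket) |
| 5 | Event Subscription | Client → Server | Subscribe to control-plane events |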
| 7 | Ready to Receive | Client → Server | Signal ready for data |
| 12 | Keep Alive Request | Server → Client | Heartbeat ping |
| 13 | Keep Alive Response | Client → Server | Heartbeat pong |
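
Named constants keep these numbers out of handler code and make logs readable. A minimal sketch; the constant names are the `RTMS_MESSAGE_TYPE` names, and `describeMsgType` is a hypothetical helper.

```javascript
// RTMS_MESSAGE_TYPE names; the numeric values match the table
const MSG = Object.freeze({
  SIGNALING_HAND_SHAKE_REQ: 1,
  SIGNALING_HAND_SHAKE_RESP: 2,
  DATA_HAND_SHAKE_REQ: 3,
  DATA_HAND_SHAKE_RESP: 4,
  CLIENT_READY_ACK: 7,
  KEEP_ALIVE_REQ: 12,
  KEEP_ALIVE_RESP: 13
});

// Reverse lookup: numeric msg_type -> constant name
const MSG_NAMES = new Map(Object.entries(MSG).map(([name, value]) => [value, name]));

// Hypothetical logging helper; unlisted types are labeled instead of dropped
function describeMsgType(msgType) {
  return MSG_NAMES.get(msgType) || `UNKNOWN(${msgType})`;
}

console.log(describeMsgType(12)); // KEEP_ALIVE_REQ
```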

## Media Message Types

| msg_type | Media Type |
|----------|------------|
| 14 | Audio |
| 15 | Video |
| 16 | Screen Share |
| 17 | Transcript |
| 18 | Chat |
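
One way to act on these types is a lookup-based router. This sketch assumes each frame on the media socket is a JSON message; `routeMediaMessage` and the handler keys are hypothetical, and the whole message is passed through so no payload field names are assumed.

```javascript
// msg_type -> hypothetical handler key
const MEDIA_KINDS = {
  14: 'audio',
  15: 'video',
  16: 'screenShare',
  17: 'transcript',
  18: 'chat'
};

// Hypothetical helper. Assumption: `raw` is a JSON string or Buffer.
// Returns true if a handler consumed the message.
function routeMediaMessage(raw, handlers) {
  const msg = JSON.parse(raw.toString());
  const handler = handlers[MEDIA_KINDS[msg.msg_type]];
  if (typeof handler !== 'function') return false; // Control message or unhandled type
  handler(msg);
  return true;
}
```

Usage: `mediaWs.on('message', (data) => routeMediaMessage(data, { transcript: console.log }))`.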

## Critical Gotchas

### 1. Only ONE Connection Per Stream!

```javascript
// WRONG - Connecting twice kicks out first connection
connectToRTMS(serverUrl, streamId);  // Connection 1
connectToRTMS(serverUrl, streamId);  // Connection 2 - kicks out Connection 1!

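// CORRECT - Track open sockets by stream ID and connect only once
const activeConnections = new Map();  // Create once, at module scope

if (!activeConnections.has(streamId)) {
  const ws = connectToRTMS(serverUrl, streamId);  // Must return the socket
  activeConnections.set(streamId, ws);
}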
```
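
The guard also has to release the entry when the socket closes, or a later reconnect is blocked forever. A minimal sketch, assuming `connect` synchronously returns a `ws`-style socket that emits `close`; `connectOnce` is a hypothetical helper.

```javascript
const socketsByStream = new Map();

// Hypothetical helper. Assumption: connect() returns a socket that emits 'close'
function connectOnce(streamId, connect) {
  const existing = socketsByStream.get(streamId);
  if (existing) return existing; // Reuse instead of kicking out the live socket

  const ws = connect();
  socketsByStream.set(streamId, ws);

  ws.once('close', () => {
    // Only release the slot if it still belongs to this socket
    if (socketsByStream.get(streamId) === ws) socketsByStream.delete(streamId);
  });
  return ws;
}
```

An in-memory `Map` only protects a single process. If several instances receive webhooks, they would need a shared lock keyed by stream ID.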

### 2. Heartbeat is MANDATORY

When you receive msg_type 12, you MUST respond with msg_type 13:

```javascript
ws.on('message', (data) => {
  const msg = JSON.parse(data);
  
  if (msg.msg_type === 12) {  // Keep Alive Request
    ws.send(JSON.stringify({ 
      msg_type: 13,  // Keep Alive Response
      timestamp: msg.timestamp 
    }));
  }
});
```
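
The same reply can be packaged for reuse on any RTMS socket, together with a client-side watchdog for connections that go silent without closing. This is a sketch: `attachHeartbeat` is hypothetical, and reusing the 65-second media tolerance as the client's silence limit is an assumption. It relies on `terminate()` from the `ws` library.

```javascript
// Hypothetical helper. Assumption: 65 s without any message means the link is dead
function attachHeartbeat(ws, silenceMs = 65000) {
  // terminate() drops the socket immediately, which triggers 'close'
  const watchdog = setTimeout(() => ws.terminate(), silenceMs);

  ws.on('message', (data) => {
    watchdog.refresh(); // Any inbound traffic restarts the countdown

    const msg = JSON.parse(data.toString());
    if (msg.msg_type === 12) {
      // Echo the server's timestamp in the Keep Alive Response
      ws.send(JSON.stringify({ msg_type: 13, timestamp: msg.timestamp }));
    }
  });

  ws.on('close', () => clearTimeout(watchdog));
}
```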

### 3. Reconnection is YOUR Responsibility

RTMS does NOT auto-reconnect. Implement your own retry logic and keep it within these server timeouts:

| Server Type | Timeout | Meaning |
|-------------|---------|---------|
| Media Server | 65 seconds | Keep-alive tolerance before the connection times out |
| Signaling Server | 60 seconds | Window to reconnect |

```javascript
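let retryDelay = 1000;  // Example starting delay in ms

ws.on('open', () => { retryDelay = 1000; });  // Reset after a successful connect

ws.on('close', () => {
  // reconnect() is app-defined: open a new socket and re-attach these handlers
  setTimeout(() => reconnect(), retryDelay);
  retryDelay = Math.min(retryDelay * 2, 30000);  // Exponential backoff, capped at 30 s
});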
```
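
Because the reconnect window is finite, it helps to know how many backoff attempts fit inside it. A minimal sketch, assuming a 1-second starting delay and ignoring the time each attempt itself takes; `backoffDelays` and `reconnectWithin` are hypothetical helpers.

```javascript
// Hypothetical helper: doubling delays whose running total fits in windowMs
function backoffDelays(windowMs, baseMs = 1000, capMs = 30000) {
  const delays = [];
  let elapsed = 0;
  for (let d = baseMs; elapsed + d <= windowMs; d = Math.min(d * 2, capMs)) {
    delays.push(d);
    elapsed += d;
  }
  return delays;
}

// Hypothetical helper. Assumption: reconnect() rejects when an attempt fails
async function reconnectWithin(windowMs, reconnect) {
  for (const delay of backoffDelays(windowMs)) {
    await new Promise((resolve) => setTimeout(resolve, delay));
    try {
      return await reconnect();
    } catch (err) {
      console.warn(`Reconnect failed after ${delay} ms wait:`, err.message);
    }
  }
  throw new Error('Reconnect window exhausted');
}

console.log(backoffDelays(60000)); // [ 1000, 2000, 4000, 8000, 16000 ]
```

With these numbers, five attempts use 31 seconds of the 60-second signaling window, and a sixth at the 30-second cap would land at 61 seconds. A lower cap fits more attempts.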

## Transcript LID Control

The transcript media handshake now supports explicit Language Identification (LID) control through `enable_lid`.

```javascript
mediaWs.send(JSON.stringify({
  msg_type: 3,
  protocol_version: 1,
  meeting_uuid: idValue,
  rtms_stream_id: streamId,
  signature,
  media_type: 8, // TRANSCRIPT
  media_params: {
    transcript: {
      content_type: 5,   // TEXT
      src_language: 9,   // English
      enable_lid: false  // Lock to src_language instead of auto-switching
    }
  }
}));
```

Use `enable_lid: false` when:

- the meeting should stay on a known language
- automatic language switching is undesirable
- you want more predictable downstream transcript processing
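
If the choice varies per meeting, the transcript parameters can be built from a single flag. A small sketch, assuming `enable_lid: true` allows auto-switching and that `src_language` is still sent in that case; `transcriptParams` and `lockLanguage` are hypothetical names.

```javascript
// Hypothetical helper: builds media_params for a transcript handshake
function transcriptParams({ srcLanguage = 9, lockLanguage = true } = {}) {
  return {
    transcript: {
      content_type: 5,           // TEXT
      src_language: srcLanguage, // 9 = English
      // Assumption: true lets the server switch languages automatically
      enable_lid: !lockLanguage
    }
  };
}

const englishOnly = transcriptParams();
const multilingual = transcriptParams({ lockLanguage: false });
```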

## Single Individual Video Subscription Flow

RTMS now supports subscribing to **one participant's camera stream at a time**.

1. Open a video media socket with `data_opt = VIDEO_SINGLE_INDIVIDUAL_STREAM`
2. Subscribe to `PARTICIPANT_VIDEO_ON` and `PARTICIPANT_VIDEO_OFF`
3. When an event arrives, choose the `user_id` you want
4. Send `VIDEO_SUBSCRIPTION_REQ` on the signaling socket
5. Wait for `VIDEO_SUBSCRIPTION_RESP`
6. Expect the newest successful subscription to replace the previous participant stream

```javascript
// Signaling socket: subscribe to control-plane events
signalingWs.send(JSON.stringify({
  msg_type: 5, // EVENT_SUBSCRIPTION
  events: [
    { event_type: 8, subscribe: true }, // PARTICIPANT_VIDEO_ON
    { event_type: 9, subscribe: true }  // PARTICIPANT_VIDEO_OFF
  ]
}));

// Signaling socket: select a participant stream
signalingWs.send(JSON.stringify({
  msg_type: 28, // VIDEO_SUBSCRIPTION_REQ
  user_id: selectedUserId,
  subscribe: true,
  timestamp: Date.now()
}));
```

The March 2026 changelog did not publish the numeric values for the new message types. Verify them against the protocol definitions before hard-coding them.
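
Choosing a `user_id` (steps 3 and 4) needs a selection policy. The sketch below stays on the current participant until their camera turns off, then falls back to the most recent camera still on. The policy and `createVideoSelector` are for illustration.

```javascript
// Values as used in this section; verify against the protocol definitions
const PARTICIPANT_VIDEO_ON = 8;
const PARTICIPANT_VIDEO_OFF = 9;
const VIDEO_SUBSCRIPTION_REQ = 28;

// Hypothetical helper: `send` receives a message object for the signaling socket
function createVideoSelector(send) {
  const camerasOn = new Set(); // Insertion order = order cameras turned on
  let selected = null;

  function select(userId) {
    selected = userId;
    send({
      msg_type: VIDEO_SUBSCRIPTION_REQ,
      user_id: userId,
      subscribe: true,
      timestamp: Date.now()
    });
  }

  // The affected users are listed in msg.event.participants
  return function onVideoEvent(eventType, msg) {
    const participants = msg.event?.participants || [];
    if (eventType === PARTICIPANT_VIDEO_ON) {
      for (const { user_id } of participants) {
        camerasOn.delete(user_id); // Re-add so this user counts as the newest
        camerasOn.add(user_id);
        if (selected === null) select(user_id);
      }
    } else if (eventType === PARTICIPANT_VIDEO_OFF) {
      for (const { user_id } of participants) camerasOn.delete(user_id);
      if (selected !== null && !camerasOn.has(selected)) {
        selected = null;
        const next = [...camerasOn].pop(); // Most recent camera still on
        if (next !== undefined) select(next);
      }
    }
  };
}
```

This updates `selected` optimistically; a stricter version would confirm it only after `VIDEO_SUBSCRIPTION_RESP` arrives.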

## Graceful Stream Closure

Your backend can now request a clean shutdown over the signaling socket:

```javascript
signalingWs.send(JSON.stringify({
  msg_type: 21, // STREAM_CLOSE_REQ
  rtms_stream_id: streamId
}));
```

Expect, in order:

1. `STREAM_CLOSE_RESP`
2. Normal connection shutdown and cleanup

Use this when your app wants deterministic teardown instead of waiting for a stop webhook or socket failure.
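
A minimal sketch of that teardown, with a timeout in case the response never arrives. `closeStream` and the 5-second timeout are hypothetical, and the numeric value of `STREAM_CLOSE_RESP` is passed in as a parameter because it has to come from the protocol definitions.

```javascript
// Hypothetical helper: resolves true if the server acknowledged, false on timeout
function closeStream(signalingWs, streamId, closeRespType, timeoutMs = 5000) {
  return new Promise((resolve) => {
    const finish = (acknowledged) => {
      clearTimeout(timer);
      signalingWs.off('message', onMessage);
      signalingWs.close();
      resolve(acknowledged);
    };

    const onMessage = (data) => {
      if (JSON.parse(data.toString()).msg_type === closeRespType) finish(true);
    };

    // Assumption: 5 s is long enough to wait for STREAM_CLOSE_RESP
    const timer = setTimeout(() => finish(false), timeoutMs);

    // Listen before sending so a fast response is not missed
    signalingWs.on('message', onMessage);
    signalingWs.send(JSON.stringify({ msg_type: 21, rtms_stream_id: streamId })); // STREAM_CLOSE_REQ
  });
}
```

Mark the stream as intentionally closed before calling this, so that your `close` handler does not start reconnecting.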

## Split vs Unified Mode

| Mode | Description | Best For |
|------|-------------|----------|
| **Split** | One connection per media type | Most use cases; the media server accepts multiple connections with different media types |
| **Unified** | One connection for all media | Real-time audio+video streaming/muxing where sync matters |
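
The difference shows up in the `media_type` value each media connection requests. A sketch using the `AUDIO(1)` and `TRANSCRIPT(8)` flags from this page, assuming a unified connection requests the bitwise OR of the flags; `planMediaConnections` is a hypothetical helper.

```javascript
const AUDIO = 1;
const TRANSCRIPT = 8;

// Hypothetical helper: returns one media_type value per socket to open
function planMediaConnections(flags, mode) {
  if (mode === 'split') return [...flags]; // One socket per media type
  if (mode === 'unified') {
    // Assumption: a single socket takes the OR of all requested flags
    return [flags.reduce((mask, flag) => mask | flag, 0)];
  }
  throw new Error(`Unknown mode: ${mode}`);
}

console.log(planMediaConnections([AUDIO, TRANSCRIPT], 'split'));   // [ 1, 8 ]
console.log(planMediaConnections([AUDIO, TRANSCRIPT], 'unified')); // [ 9 ]
```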

## Low-Level Connection Example

```javascript
const WebSocket = require('ws');
const crypto = require('crypto');

async function connectRTMS(webhookPayload) {
  const { server_urls, rtms_stream_id } = webhookPayload;
  // meeting_uuid for meetings/webinars, session_id for Video SDK
  const idValue = webhookPayload.meeting_uuid || webhookPayload.session_id;
  
  // Generate signature
  const signature = crypto
    .createHmac('sha256', process.env.ZOOM_CLIENT_SECRET)
    .update(`${process.env.ZOOM_CLIENT_ID},${idValue},${rtms_stream_id}`)
    .digest('hex');
  
  // Connect to signaling server
  const signalingWs = new WebSocket(server_urls, {
    headers: {
      'X-Zoom-RTMS-Stream-Id': rtms_stream_id,
      'X-Zoom-RTMS-Signature': signature
    }
  });
  
  signalingWs.on('open', () => {
    // Send handshake request
    signalingWs.send(JSON.stringify({
      msg_type: 1,
      protocol_version: 1,
      client_id: process.env.ZOOM_CLIENT_ID,
      meeting_uuid: idValue,          // Works for both meeting_uuid and session_id
      stream_id: rtms_stream_id,
      signature: signature,
      media_type: 9  // AUDIO(1) | TRANSCRIPT(8)
    }));
  });
  
  signalingWs.on('message', (data) => {
    const msg = JSON.parse(data);
    
    switch (msg.msg_type) {
      case 2:  // Handshake response
        // connectMediaServer is app-defined: open the media socket and send msg_type 3
        connectMediaServer(msg.media_server_url);
        break;
      case 12:  // Keep alive request
        signalingWs.send(JSON.stringify({ msg_type: 13, timestamp: msg.timestamp }));
        break;
    }
  });
  
  signalingWs.on('error', (error) => {
    console.error('Signaling error:', error);
  });
  
  signalingWs.on('close', (code, reason) => {
    console.log('Signaling closed:', code, reason);
    // Implement reconnection logic
  });
}
```
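
The example leaves `connectMediaServer` to your app. The media side (steps 8 to 12 of the flow) might look like the sketch below, which your `connectMediaServer` could call after creating the media socket. `wireMediaSocket`, `ctx`, and `onMedia` are hypothetical; sending msg_type 7 on the signaling socket with `rtms_stream_id`, and treating `status_code === 0` as success, are assumptions to check against the protocol definitions.

```javascript
// Hypothetical helper: ctx = { idValue, streamId, signature, mediaType }
function wireMediaSocket(mediaWs, signalingWs, ctx, onMedia) {
  mediaWs.on('open', () => {
    mediaWs.send(JSON.stringify({
      msg_type: 3,  // Media handshake request
      protocol_version: 1,
      meeting_uuid: ctx.idValue,
      rtms_stream_id: ctx.streamId,
      signature: ctx.signature,
      media_type: ctx.mediaType
    }));
  });

  mediaWs.on('message', (data) => {
    const msg = JSON.parse(data.toString());

    if (msg.msg_type === 4) {
      // Assumption: status_code 0 means the subscription was accepted
      if (msg.status_code !== 0) {
        console.error('Media handshake failed:', msg);
        return;
      }
      // Assumption: Ready to Receive goes over the signaling socket
      signalingWs.send(JSON.stringify({ msg_type: 7, rtms_stream_id: ctx.streamId }));
    } else if (msg.msg_type === 12) {
      mediaWs.send(JSON.stringify({ msg_type: 13, timestamp: msg.timestamp }));
    } else if (msg.msg_type >= 14 && msg.msg_type <= 18) {
      onMedia(msg);  // Audio, video, screen share, transcript, or chat
    }
  });
}
```

Passing the sockets in as arguments keeps the handshake logic testable without a live server.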

## Resources

- **RTMS_CONNECTION_FLOW.md**: https://github.com/zoom/rtms-samples/blob/main/RTMS_CONNECTION_FLOW.md
- **ARCHITECTURE.md**: https://github.com/zoom/rtms-samples/blob/main/ARCHITECTURE.md
- **TROUBLESHOOTING.md**: https://github.com/zoom/rtms-samples/blob/main/TROUBLESHOOTING.md
