# RTMS Data Types

Reference for the enums and constants used by Zoom Realtime Media Streams (RTMS).

## Message Types (RTMS_MESSAGE_TYPE)

| Value | Name | Direction | Description |
|-------|------|-----------|-------------|
| 0 | UNDEFINED | - | Default |
| 1 | SIGNALING_HAND_SHAKE_REQ | Client -> Server | Signaling handshake request |
| 2 | SIGNALING_HAND_SHAKE_RESP | Server -> Client | Signaling handshake response |
| 3 | DATA_HAND_SHAKE_REQ | Client -> Server | Media handshake request |
| 4 | DATA_HAND_SHAKE_RESP | Server -> Client | Media handshake response |
| 5 | EVENT_SUBSCRIPTION | Client -> Server | Subscribe/unsubscribe events |
| 6 | EVENT_UPDATE | Server -> Client | Event notification |
| 7 | CLIENT_READY_ACK | Client -> Server | Ready to receive media |
| 8 | STREAM_STATE_UPDATE | Server -> Client | Stream state changed |
| 9 | SESSION_STATE_UPDATE | Server -> Client | Session state changed |
| 10 | SESSION_STATE_REQ | Client -> Server | Request session state |
| 11 | SESSION_STATE_RESP | Server -> Client | Session state response |
| 12 | KEEP_ALIVE_REQ | Server -> Client | Heartbeat ping |
| 13 | KEEP_ALIVE_RESP | Client -> Server | Heartbeat pong |
| 14 | MEDIA_DATA_AUDIO | Server -> Client | Audio data |
| 15 | MEDIA_DATA_VIDEO | Server -> Client | Video data |
| 16 | MEDIA_DATA_SHARE | Server -> Client | Screen share data |
| 17 | MEDIA_DATA_TRANSCRIPT | Server -> Client | Transcript data |
| 18 | MEDIA_DATA_CHAT | Server -> Client | Chat data |
| 19 | STREAM_STATE_REQ | Client -> Server | Request stream state |
| 20 | STREAM_STATE_RESP | Server -> Client | Stream state response |
| 21 | STREAM_CLOSE_REQ | Client -> Server | Request graceful stream shutdown |
| 22 | STREAM_CLOSE_RESP | Server -> Client | Response to close stream request |
| 23 | META_DATA_AUDIO | Server -> Client | Audio metadata |
| 24 | META_DATA_VIDEO | Server -> Client | Reserved video metadata |
| 25 | META_DATA_SHARE | Server -> Client | Reserved share metadata |
| 26 | META_DATA_TRANSCRIPT | Server -> Client | Reserved transcript metadata |
| 27 | META_DATA_CHAT | Server -> Client | Reserved chat metadata |
| 28 | VIDEO_SUBSCRIPTION_REQ | Client -> Server | Subscribe or unsubscribe one participant video stream |
| 29 | VIDEO_SUBSCRIPTION_RESP | Server -> Client | Response to participant video subscription |
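
Clients switch on the message type of each incoming frame, and a `KEEP_ALIVE_REQ` (12) needs a `KEEP_ALIVE_RESP` (13) in return. A minimal sketch, assuming JSON text frames with `msg_type` and `timestamp` fields and a response that echoes the timestamp (the field names, the echo, and the `reply_for` helper are assumptions):

```python
import json
from enum import IntEnum
from typing import Optional


class MsgType(IntEnum):
    # Subset of RTMS_MESSAGE_TYPE
    KEEP_ALIVE_REQ = 12
    KEEP_ALIVE_RESP = 13


def reply_for(raw: str) -> Optional[str]:
    """Hypothetical helper: return the frame to send back, or None."""
    msg = json.loads(raw)
    # Assumption: the type field is named "msg_type".
    if msg.get("msg_type") == MsgType.KEEP_ALIVE_REQ:
        # Assumption: the response echoes the request's "timestamp".
        return json.dumps({
            "msg_type": int(MsgType.KEEP_ALIVE_RESP),
            "timestamp": msg.get("timestamp"),
        })
    # This sketch answers heartbeats only.
    return None


print(reply_for('{"msg_type": 12, "timestamp": 1000}'))
```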

## Event Types (RTMS_EVENT_TYPE)

| Value | Name | Description |
|-------|------|-------------|
| 0 | UNDEFINED | Default |
| 1 | FIRST_PACKET_TIMESTAMP | First packet received |
| 2 | ACTIVE_SPEAKER_CHANGE | Active speaker changed |
| 3 | PARTICIPANT_JOIN | Participant joined |
| 4 | PARTICIPANT_LEAVE | Participant left |
| 5 | SHARING_START | Screen sharing started |
| 6 | SHARING_STOP | Screen sharing stopped |
| 7 | MEDIA_CONNECTION_INTERRUPTED | Connection interrupted |
| 8 | PARTICIPANT_VIDEO_ON | Participant camera turned on |
| 9 | PARTICIPANT_VIDEO_OFF | Participant camera turned off |

## Zoom Contact Center Voice Event Types (RTMS_ZCC_VOICE_EVENT_TYPE)

| Value | Name | Description |
|-------|------|-------------|
| 0 | UNDEFINED | Default |
| 8 | CONSUMER_ANSWERED | Consumer answered the call |
| 9 | CONSUMER_END | Consumer ended the call |
| 10 | USER_ANSWERED | User or agent answered the call |
| 11 | USER_END | User or agent ended the call |
| 12 | USER_HOLD | User placed the call on hold |
| 13 | USER_UNHOLD | User resumed the call |
| 14 | MONITOR_STARTED | Monitoring started |
| 15 | MONITOR_TRANSITIONED | Monitoring transitioned |
| 16 | MONITOR_ENDED | Monitoring ended |
| 17 | TAKEOVER_STARTED | Takeover started |
| 18 | TRANSFER_INITIATED | Transfer initiated |
| 19 | TRANSFER_CANCELED | Transfer canceled |
| 20 | TRANSFER_ACCEPTED | Transfer accepted |
| 21 | TRANSFER_COMPLETED | Transfer completed |
| 22 | TRANSFER_REJECTED | Transfer rejected |
| 23 | TRANSFER_TIMEOUT | Transfer timed out |
| 24 | CONFERENCE_CANCELED | Conference canceled |
| 25 | CONFERENCE_PARTICIPANT_CANCELED | Conference participant canceled |
| 26 | CONFERENCE_PARTICIPANT_INVITED | Conference participant invited |
| 27 | CONFERENCE_PARTICIPANT_REJECTED | Conference participant rejected |
| 28 | CONFERENCE_PARTICIPANT_TIMEOUT | Conference participant timed out |
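
Values 8 and 9 appear in both `RTMS_EVENT_TYPE` and `RTMS_ZCC_VOICE_EVENT_TYPE` with different meanings, so the number alone is ambiguous. A minimal sketch of decoding by stream context, assuming the caller already knows whether the stream is Contact Center voice (the `event_name` helper and `zcc_voice` flag are hypothetical):

```python
# Overlapping subset of RTMS_EVENT_TYPE
RTMS_EVENTS = {8: "PARTICIPANT_VIDEO_ON", 9: "PARTICIPANT_VIDEO_OFF"}

# Overlapping subset of RTMS_ZCC_VOICE_EVENT_TYPE
ZCC_VOICE_EVENTS = {8: "CONSUMER_ANSWERED", 9: "CONSUMER_END"}


def event_name(value: int, zcc_voice: bool) -> str:
    """Hypothetical helper: pick the enum from the stream context."""
    table = ZCC_VOICE_EVENTS if zcc_voice else RTMS_EVENTS
    # Values missing from these partial tables get a readable fallback label.
    return table.get(value, f"UNKNOWN({value})")


print(event_name(8, zcc_voice=False))  # PARTICIPANT_VIDEO_ON
print(event_name(8, zcc_voice=True))   # CONSUMER_ANSWERED
```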

## Status Codes (RTMS_STATUS_CODE)

| Value | Name | Description |
|-------|------|-------------|
| 0 | STATUS_OK | Success |
| 1 | STATUS_INVALID_MESSAGE_TYPE | Invalid message type |
| 2 | STATUS_INVALID_RTMS_STREAM_ID | Invalid RTMS stream ID |
| 3 | STATUS_INVALID_SIGNATURE | Invalid signature |
| 4 | STATUS_INVALID_PAYLOAD | Invalid payload |
| 5 | STATUS_INVALID_EVENTS | Invalid event list |
| 6 | STATUS_INVALID_EVENT_TYPE | Invalid event type |
| 7 | STATUS_INVALID_MEDIA_TYPE | Invalid media type |
| 8 | STATUS_DUPLICATE_SIGNAL_REQUEST | Duplicate signaling connection |
| 9 | STATUS_MEDIA_TYPE_AUDIO_NOT_SUPPORT | Audio stream not supported |
| 10 | STATUS_MEDIA_TYPE_VIDEO_NOT_SUPPORT | Video stream not supported |
| 11 | STATUS_MEDIA_TYPE_DESKSHARE_NOT_SUPPORT | Screen share stream not supported |
| 12 | STATUS_MEDIA_TYPE_TRANSCRIPT_NOT_SUPPORT | Transcript stream not supported |
| 13 | STATUS_MEDIA_TYPE_CHAT_NOT_SUPPORT | Chat stream not supported |
| 14 | STATUS_MEDIA_TYPE_INVALID_VALUE | Invalid media type value |
| 15 | STATUS_MEDIA_DATA_ALL_CONNECTION_EXIST | All media data connections already exist |
| 16 | STATUS_DUPLICATE_MEDIA_DATA_CONNECTION | Duplicate media data connection |
| 17 | STATUS_INVALID_MEDIA_PARAMS | Invalid media params |
| 18 | STATUS_INVALID_MEDIA_AUDIO_PARAMS | Invalid audio params |
| 19 | STATUS_INVALID_MEDIA_AUDIO_CONTENT_TYPE | Invalid audio content type |
| 20 | STATUS_INVALID_MEDIA_AUDIO_SAMPLE_RATE | Invalid audio sample rate |
| 21 | STATUS_INVALID_MEDIA_AUDIO_CHANNEL | Invalid audio channel count |
| 22 | STATUS_INVALID_MEDIA_AUDIO_CODEC | Invalid audio codec |
| 23 | STATUS_INVALID_MEDIA_AUDIO_DATA_OPT | Invalid audio data option |
| 24 | STATUS_INVALID_MEDIA_AUDIO_SEND_RATE | Invalid audio send rate |
| 25 | STATUS_INVALID_MEDIA_VIDEO_PARAMS | Invalid video params |
| 26 | STATUS_INVALID_MEDIA_VIDEO_CONTENT_TYPE | Invalid video content type |
| 27 | STATUS_INVALID_MEDIA_VIDEO_CODEC | Invalid video codec |
| 28 | STATUS_INVALID_MEDIA_VIDEO_RESOLUTION | Invalid video resolution |
| 29 | STATUS_INVALID_MEDIA_VIDEO_DATA_OPT | Invalid video data option |
| 30 | STATUS_INVALID_MEDIA_VIDEO_FPS | Invalid video FPS |
| 31 | STATUS_INVALID_MEDIA_DESKSHARE_PARAMS | Invalid deskshare params |
| 32 | STATUS_INVALID_MEDIA_DESKSHARE_CONTENT_TYPE | Invalid deskshare content type |
| 33 | STATUS_INVALID_MEDIA_DESKSHARE_CODEC | Invalid deskshare codec |
| 34 | STATUS_INVALID_MEDIA_DESKSHARE_RESOLUTION | Invalid deskshare resolution |
| 35 | STATUS_INVALID_MEDIA_DESKSHARE_FPS | Invalid deskshare FPS |
| 36 | STATUS_INVALID_MEDIA_TRANSCRIPT_PARAMS | Invalid transcript params |
| 37 | STATUS_INVALID_MEDIA_TRANSCRIPT_CONTENT_TYPE | Invalid transcript content type |
| 38 | STATUS_INVALID_MEDIA_CHAT_PARAMS | Invalid chat params |
| 39 | STATUS_INVALID_MEDIA_CHAT_CONTENT_TYPE | Invalid chat content type |
| 40 | STATUS_INVALID_RTMS_SESSION_ID | Invalid RTMS session ID |
| 41 | STATUS_INVALID_CLIENT_READY_ACK | Invalid client ready ack |
| 42 | STATUS_INVALID_EVENT_SUBSCRIBE | Invalid event subscription payload |
| 43 | STATUS_INVALID_MEDIA_TRANSCRIPT_SROUCE_LANGUAGE | Invalid transcript source language |
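
The parameter-validation codes cluster by media type, which helps narrow down the part of a handshake that was rejected. A minimal sketch that groups codes by their names in the table (the grouping and the `rejected_params` helper are illustrative, not part of RTMS):

```python
from typing import Optional

# Grouping inferred from the status code names; not an official RTMS mapping.
PARAM_ERROR_CODES = {
    "audio": set(range(18, 25)),      # 18-24
    "video": set(range(25, 31)),      # 25-30
    "deskshare": set(range(31, 36)),  # 31-35
    "transcript": {36, 37, 43},       # 43 is the source language error
    "chat": {38, 39},
}


def rejected_params(status_code: int) -> Optional[str]:
    """Hypothetical helper: name the media params a status code points at."""
    for media, codes in PARAM_ERROR_CODES.items():
        if status_code in codes:
            return media
    # Success, or an error not tied to one media type's params.
    return None


print(rejected_params(20))  # audio
print(rejected_params(43))  # transcript
```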

## Media Data Types (MEDIA_DATA_TYPE)

Each type is a single bit. Combine types with bitwise OR:

| Value | Name | Bit expression |
|-------|------|----------|
| 1 | AUDIO | 0x01 |
| 2 | VIDEO | 0x01 << 1 |
| 4 | DESKSHARE | 0x01 << 2 |
| 8 | TRANSCRIPT | 0x01 << 3 |
| 16 | CHAT | 0x01 << 4 |
| 32 | ALL | 0x01 << 5 |

**Common combinations**:
- Audio + Transcript: `1 | 8 = 9`
- Audio + Video: `1 | 2 = 3`
- All media: `32` (the dedicated `ALL` flag, not the OR of the five individual flags, which is `31`)
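
These masks map directly onto a flag enum. A minimal sketch, assuming `ALL` should count as covering every individual type when checking a mask (the `includes` helper is hypothetical):

```python
from enum import IntFlag


class MediaType(IntFlag):
    AUDIO = 0x01
    VIDEO = 0x01 << 1
    DESKSHARE = 0x01 << 2
    TRANSCRIPT = 0x01 << 3
    CHAT = 0x01 << 4
    ALL = 0x01 << 5


def includes(mask: int, media: MediaType) -> bool:
    """Hypothetical helper: is `media` requested by `mask`?"""
    # Assumption: ALL covers every type. It shares no bits with the
    # individual flags, so it has to be tested explicitly.
    return bool(mask & (media | MediaType.ALL))


print(int(MediaType.AUDIO | MediaType.TRANSCRIPT))  # 9
print(includes(32, MediaType.CHAT))                 # True
```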

## Content Types (MEDIA_CONTENT_TYPE)

| Value | Name | Description |
|-------|------|-------------|
| 0 | UNDEFINED | Default |
| 1 | RTP | Real-time audio/video |
| 2 | RAW_AUDIO | Raw audio data |
| 3 | RAW_VIDEO | Raw video data |
| 4 | FILE_STREAM | File stream |
| 5 | TEXT | Text (transcript, chat) |

## Payload Types / Codecs (MEDIA_PAYLOAD_TYPE)

| Value | Name | Use |
|-------|------|-----|
| 0 | UNDEFINED | - |
| 1 | L16 | Audio - PCM uncompressed |
| 2 | G711 | Audio - compressed |
| 3 | G722 | Audio - compressed |
| 4 | OPUS | Audio - compressed |
| 5 | JPG | Video/Share - when fps <= 5 |
| 6 | PNG | Video/Share - when fps <= 5 |
| 7 | H264 | Video/Share - when fps > 5 |
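
For video and screen share, the frame rate determines the codec. A minimal sketch of that rule, assuming JPG as the default at low frame rates (the `video_codec` helper and `prefer_png` option are hypothetical):

```python
# Video/share values from MEDIA_PAYLOAD_TYPE
JPG, PNG, H264 = 5, 6, 7


def video_codec(fps: int, prefer_png: bool = False) -> int:
    """Hypothetical helper: choose a payload type for the requested fps."""
    if fps > 5:
        return H264
    # At fps <= 5 either image format applies; defaulting to JPG is an assumption.
    return PNG if prefer_png else JPG


print(video_codec(5))   # 5 (JPG)
print(video_codec(25))  # 7 (H264)
```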

## Media Data Options (MEDIA_DATA_OPTION)

| Value | Name | Description |
|-------|------|-------------|
| 0 | UNDEFINED | - |
| 1 | AUDIO_MIXED_STREAM | All audio combined |
| 2 | AUDIO_MULTI_STREAMS | Per-participant audio |
| 3 | VIDEO_SINGLE_ACTIVE_STREAM | Active speaker video |
| 4 | VIDEO_SINGLE_INDIVIDUAL_STREAM | One manually selected participant video stream |

## Media Resolution (MEDIA_RESOLUTION)

| Value | Name | Pixels |
|-------|------|--------|
| 1 | SD | 854x480 or 640x360 |
| 2 | HD | 1280x720 |
| 3 | FHD | 1920x1080 |
| 4 | QHD | 2560x1440 |

## Audio Sample Rate (AUDIO_SAMPLE_RATE)

| Value | Name | Rate |
|-------|------|------|
| 0 | SR_8K | 8000 Hz |
| 1 | SR_16K | 16000 Hz |
| 2 | SR_32K | 32000 Hz |
| 3 | SR_48K | 48000 Hz |

## Audio Channel (AUDIO_CHANNEL)

| Value | Name | Note |
|-------|------|------|
| 1 | MONO | Default |
| 2 | STEREO | Supported only with the OPUS codec |
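
Two details are easy to miss: `AUDIO_SAMPLE_RATE` values are enum indices rather than hertz, and the channel choice is constrained by the codec. A minimal sketch that checks the channel rule locally and sizes an L16 (16-bit PCM) buffer (both helper names are hypothetical):

```python
# AUDIO_SAMPLE_RATE enum value -> hertz
SAMPLE_RATE_HZ = {0: 8000, 1: 16000, 2: 32000, 3: 48000}
L16, OPUS = 1, 4
MONO, STEREO = 1, 2


def check_channel(codec: int, channel: int) -> None:
    """Hypothetical helper: reject stereo with any codec other than OPUS."""
    if channel == STEREO and codec != OPUS:
        raise ValueError("STEREO requires the OPUS codec")


def l16_bytes(sample_rate: int, duration_ms: int) -> int:
    """Hypothetical helper: size of a mono L16 chunk (2 bytes per sample)."""
    samples = SAMPLE_RATE_HZ[sample_rate] * duration_ms // 1000
    return samples * 2


check_channel(L16, MONO)
print(l16_bytes(1, 20))  # 640 bytes for 20 ms at SR_16K
```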

## Session State (RTMS_SESSION_STATE)

| Value | Name | Description |
|-------|------|-------------|
| 0 | INACTIVE | Default |
| 1 | INITIALIZE | Session initializing |
| 2 | STARTED | Session started |
| 3 | PAUSED | Session paused |
| 4 | RESUMED | Session resumed |
| 5 | STOPPED | Session stopped |

## Stream State (RTMS_STREAM_STATE)

| Value | Name | Description |
|-------|------|-------------|
| 0 | INACTIVE | Default |
| 1 | ACTIVE | Stream is delivering media |
| 2 | INTERRUPTED | Connection interrupted |
| 3 | TERMINATING | Stream is shutting down |
| 4 | TERMINATED | Stream has ended |
| 5 | PAUSED | Paused |
| 6 | RESUMED | Resumed |
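
Session and stream states reuse numbers with different meanings: 3 is `PAUSED` for a session but `TERMINATING` for a stream. A minimal sketch that selects the enum from the message type, assuming types 8 and 20 carry a stream state and types 9 and 11 carry a session state, as their names suggest (the `state_name` helper is hypothetical):

```python
# List index equals the enum value.
SESSION_STATES = ["INACTIVE", "INITIALIZE", "STARTED", "PAUSED", "RESUMED", "STOPPED"]
STREAM_STATES = ["INACTIVE", "ACTIVE", "INTERRUPTED", "TERMINATING",
                 "TERMINATED", "PAUSED", "RESUMED"]


def state_name(msg_type: int, state: int) -> str:
    """Hypothetical helper: decode a state value for its message type."""
    # Assumption: STREAM_STATE_UPDATE (8) and STREAM_STATE_RESP (20) use stream states.
    if msg_type in (8, 20):
        return STREAM_STATES[state]
    # Assumption: SESSION_STATE_UPDATE (9) and SESSION_STATE_RESP (11) use session states.
    if msg_type in (9, 11):
        return SESSION_STATES[state]
    raise ValueError(f"message type {msg_type} is not a state message")


print(state_name(9, 3))  # PAUSED
print(state_name(8, 3))  # TERMINATING
```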

## Stop Reasons (RTMS_STOP_REASON)

| Value | Name | Description |
|-------|------|-------------|
| 0 | UNDEFINED | Default |
| 1 | STOP_BC_HOST_TRIGGERED | Host stopped |
| 2 | STOP_BC_USER_TRIGGERED | User stopped |
| 3 | STOP_BC_USER_LEFT | User left meeting |
| 4 | STOP_BC_USER_EJECTED | User ejected by host |
| 5 | STOP_BC_HOST_DISABLED_APP | Host disabled app |
| 6 | STOP_BC_MEETING_ENDED | Meeting ended |
| 7 | STOP_BC_STREAM_CANCELED | Stream canceled |
| 8 | STOP_BC_STREAM_REVOKED | Stream revoked (delete the assets from this stream) |
| 9 | STOP_BC_ALL_APPS_DISABLED | All apps disabled |
| 10 | STOP_BC_INTERNAL_EXCEPTION | Internal error |
| 11 | STOP_BC_CONNECTION_TIMEOUT | Connection timeout |
| 12 | STOP_BC_INSTANCE_CONNECTION_INTERRUPTED | Instance/media connection interrupted |
| 13 | STOP_BC_SIGNAL_CONNECTION_INTERRUPTED | Signaling connection interrupted |
| 14 | STOP_BC_DATA_CONNECTION_INTERRUPTED | Data connection interrupted |
| 15 | STOP_BC_SIGNAL_CONNECTION_CLOSED_ABNORMALLY | Signaling connection closed abnormally |
| 16 | STOP_BC_DATA_CONNECTION_CLOSED_ABNORMALLY | Data connection closed abnormally |
| 17 | STOP_BC_EXIT_SIGNAL | Exit signal received |
| 18 | STOP_BC_AUTHENTICATION_FAILURE | Authentication failed |
| 19 | STOP_BC_AWAIT_RECONNECTION_TIMEOUT | Timed out waiting for reconnection |
| 20 | STOP_BC_RECEIVER_REQUEST_CLOSE | Receiver requested stream close |
| 21 | STOP_BC_CUSTOMER_DISCONNECTED | Contact Center customer disconnected |
| 22 | STOP_BC_AGENT_DISCONNECTED | Contact Center agent disconnected |
| 23 | STOP_BC_ADMIN_DISABLED_APP | Admin disabled app |
| 24 | STOP_BC_KEEP_ALIVE_TIMEOUT | Three keep-alive requests missed |
| 25 | STOP_BC_MANUAL_API_TRIGGERED | Stop triggered through the Zoom Contact Center (ZCC) Voice API |
| 26 | STOP_BC_STREAMING_NOT_SUPPORTED | Queue does not support streaming |
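
A stop handler can branch on the reason code. In this minimal sketch, only the cleanup on `STOP_BC_STREAM_REVOKED` comes from the table; the connection-failure grouping, the action labels, and the `on_stop` helper are assumptions for illustration:

```python
STREAM_REVOKED = 8

# Assumption: codes whose names describe a lost or timed-out connection.
CONNECTION_FAILURES = {11, 12, 13, 14, 15, 16, 19, 24}


def on_stop(reason: int) -> str:
    """Hypothetical helper: map a stop reason to an app-defined action label."""
    if reason == STREAM_REVOKED:
        return "delete_assets"
    if reason in CONNECTION_FAILURES:
        return "report_connection_failure"
    # Everything else: release local resources for this stream.
    return "close"


print(on_stop(8))   # delete_assets
print(on_stop(24))  # report_connection_failure
```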

## Transcript Languages (RTMS_TRANSCRIPT_LANGUAGE)

| Value | Name | Language |
|-------|------|----------|
| -1 | LANGUAGE_ID_NONE | None/Auto-detect |
| 0 | LANGUAGE_ID_ARABIC | Arabic |
| 1 | LANGUAGE_ID_BENGALI | Bengali |
| 2 | LANGUAGE_ID_CANTONESE | Cantonese |
| 3 | LANGUAGE_ID_CATALAN | Catalan |
| 4 | LANGUAGE_ID_CHINESE_SIMPLIFIED | Chinese (Simplified) |
| 5 | LANGUAGE_ID_CHINESE_TRADITIONAL | Chinese (Traditional) |
| 6 | LANGUAGE_ID_CZECH | Czech |
| 7 | LANGUAGE_ID_DANISH | Danish |
| 8 | LANGUAGE_ID_DUTCH | Dutch |
| **9** | **LANGUAGE_ID_ENGLISH** | **English (Default)** |
| 10 | LANGUAGE_ID_ESTONIAN | Estonian |
| 11 | LANGUAGE_ID_FINNISH | Finnish |
| 12 | LANGUAGE_ID_FRENCH_CANADA | French (Canada) |
| 13 | LANGUAGE_ID_FRENCH_FRANCE | French (France) |
| 14 | LANGUAGE_ID_GERMAN | German |
| 15 | LANGUAGE_ID_HEBREW | Hebrew |
| 16 | LANGUAGE_ID_HINDI | Hindi |
| 17 | LANGUAGE_ID_HUNGARIAN | Hungarian |
| 18 | LANGUAGE_ID_INDONESIAN | Indonesian |
| 19 | LANGUAGE_ID_ITALIAN | Italian |
| 20 | LANGUAGE_ID_JAPANESE | Japanese |
| 21 | LANGUAGE_ID_KOREAN | Korean |
| 22 | LANGUAGE_ID_MALAY | Malay |
| 23 | LANGUAGE_ID_PERSIAN | Persian |
| 24 | LANGUAGE_ID_POLISH | Polish |
| 25 | LANGUAGE_ID_PORTUGUESE | Portuguese |
| 26 | LANGUAGE_ID_ROMANIAN | Romanian |
| 27 | LANGUAGE_ID_RUSSIAN | Russian |
| 28 | LANGUAGE_ID_SPANISH | Spanish |
| 29 | LANGUAGE_ID_SWEDISH | Swedish |
| 30 | LANGUAGE_ID_TAGALOG | Tagalog |
| 31 | LANGUAGE_ID_TAMIL | Tamil |
| 32 | LANGUAGE_ID_TELUGU | Telugu |
| 33 | LANGUAGE_ID_THAI | Thai |
| 34 | LANGUAGE_ID_TURKISH | Turkish |
| 35 | LANGUAGE_ID_UKRAINIAN | Ukrainian |
| 36 | LANGUAGE_ID_VIETNAMESE | Vietnamese |

## Transcript Handshake Controls

Transcript media handshakes use two fields to control language:

- `src_language`: the requested transcription language
- `enable_lid`: boolean that turns Language Identification (LID) on or off

Behavior:

- `enable_lid: true` or omitted: RTMS can automatically switch languages during transcription
- `enable_lid: false`: RTMS stays on `src_language` and does not auto-switch
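
Because omitting `enable_lid` leaves auto-switching on, pinning a language requires an explicit `false`. A minimal sketch of the transcript parameters, assuming `src_language` takes an `RTMS_TRANSCRIPT_LANGUAGE` value and that a `content_type` field carries `TEXT` (5); the `transcript_params` helper is hypothetical:

```python
import json

TEXT = 5                  # MEDIA_CONTENT_TYPE
LANGUAGE_ID_ENGLISH = 9   # RTMS_TRANSCRIPT_LANGUAGE default
LANGUAGE_ID_JAPANESE = 20


def transcript_params(language: int = LANGUAGE_ID_ENGLISH, pin: bool = False) -> dict:
    """Hypothetical helper: build the transcript part of a media handshake."""
    return {
        "content_type": TEXT,      # Assumption: field name
        "src_language": language,  # Assumption: numeric language ID
        "enable_lid": not pin,     # False keeps RTMS on src_language
    }


print(json.dumps(transcript_params(LANGUAGE_ID_JAPANESE, pin=True)))
```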

## Next Steps

- **[Media Types](media-types.md)** - Parameter configurations
- **[Connection](connection.md)** - Protocol details
- **[Manual WebSocket](../examples/manual-websocket.md)** - Implementation
