# Zoom RTMS Environment Variables

## Standard `.env` keys

| Variable | Required | Used for | Where to find |
| --- | --- | --- | --- |
| `ZOOM_CLIENT_ID` | OAuth mode | RTMS subscription/auth (Meetings/Webinars mode) | Zoom Marketplace -> OAuth app credentials |
| `ZOOM_CLIENT_SECRET` | OAuth mode | RTMS subscription/auth (Meetings/Webinars mode) | Zoom Marketplace -> OAuth app credentials |
| `ZOOM_ACCOUNT_ID` | S2S OAuth mode | Account-level RTMS token grants | Zoom Marketplace -> Server-to-Server OAuth app credentials |
| `ZOOM_VIDEO_SDK_KEY` | Video SDK RTMS mode | RTMS with Video SDK sessions | Zoom Marketplace -> Video SDK app credentials |
| `ZOOM_VIDEO_SDK_SECRET` | Video SDK RTMS mode | Video SDK session auth/signing | Zoom Marketplace -> Video SDK app credentials |
| `ZOOM_SECRET_TOKEN` or `WEBHOOK_SECRET_TOKEN` | When validating events | Event signature verification | Zoom Marketplace -> Event Subscriptions -> Secret Token |
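
A minimal sketch of how the secret token might be resolved and used for event signature verification. The helper names are hypothetical, and preferring `ZOOM_SECRET_TOKEN` when both keys are set is an assumption. The signing scheme (HMAC-SHA256 over `v0:{timestamp}:{body}`, delivered in the `x-zm-request-timestamp` and `x-zm-signature` headers) is also assumed here, so confirm it against Zoom's webhook documentation.

```python
import hashlib
import hmac
import os
from typing import Mapping


def get_secret_token(env: Mapping[str, str] = os.environ) -> str:
    """Hypothetical helper: return the secret token from either accepted key."""
    # Assumption: ZOOM_SECRET_TOKEN wins when both keys are set.
    token = env.get("ZOOM_SECRET_TOKEN") or env.get("WEBHOOK_SECRET_TOKEN")
    if not token:
        raise RuntimeError("Set ZOOM_SECRET_TOKEN or WEBHOOK_SECRET_TOKEN")
    return token


def verify_event_signature(
    secret: str, timestamp: str, raw_body: bytes, signature: str
) -> bool:
    """Hypothetical helper: check a received signature against the raw body."""
    # Assumption: the signed message is "v0:{timestamp}:{body}" and the
    # signature header value is "v0=" followed by the hex digest.
    message = b"v0:" + timestamp.encode() + b":" + raw_body
    digest = hmac.new(secret.encode(), message, hashlib.sha256).hexdigest()
    # Constant-time comparison avoids leaking match length through timing.
    return hmac.compare_digest(f"v0={digest}".encode(), signature.encode())
```

The sketch takes the raw request bytes because re-serializing parsed JSON can change whitespace or key order and break the match.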

## Connection tuning (optional)

- `RTMS_CONNECTION_TIMEOUT_MS`
- `RTMS_CONNECTION_MAX_ATTEMPTS`
- `RTMS_CONNECTION_RETRY_DELAY_MS`
- `RTMS_RECONNECT_MAX_ATTEMPTS`
- `RTMS_RECONNECT_BASE_DELAY_MS`
- `RTMS_KEEPALIVE_INTERVAL_MS`
- `RTMS_KEEPALIVE_TIMEOUT_MS`
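
A minimal sketch of reading these keys with fallbacks, where `_MS` values are milliseconds and `_MAX_ATTEMPTS` values are counts. The default values are those of the RTMS bot example (`examples/rtms-bot.md`), and the helper names are hypothetical. `RTMS_RECONNECT_BASE_DELAY_MS` is the base of an exponential backoff.

```python
import os
from typing import Dict, List, Mapping

# Defaults from the RTMS bot example.
DEFAULTS: Dict[str, int] = {
    "RTMS_CONNECTION_TIMEOUT_MS": 10_000,
    "RTMS_CONNECTION_MAX_ATTEMPTS": 5,
    "RTMS_CONNECTION_RETRY_DELAY_MS": 5_000,
    "RTMS_RECONNECT_MAX_ATTEMPTS": 3,
    "RTMS_RECONNECT_BASE_DELAY_MS": 2_000,
    "RTMS_KEEPALIVE_INTERVAL_MS": 5_000,
    "RTMS_KEEPALIVE_TIMEOUT_MS": 15_000,
}


def load_tuning(env: Mapping[str, str] = os.environ) -> Dict[str, int]:
    """Hypothetical helper: parse each key as a non-negative integer."""
    tuning: Dict[str, int] = {}
    for name, default in DEFAULTS.items():
        raw = env.get(name, "").strip()
        # Unset or blank keys use the default; int() rejects non-numeric text.
        value = int(raw) if raw else default
        if value < 0:
            raise ValueError(f"{name} must be non-negative, got {value}")
        tuning[name] = value
    return tuning


def reconnect_delays_ms(tuning: Mapping[str, int]) -> List[int]:
    """Hypothetical helper: one delay per reconnect attempt."""
    base = tuning["RTMS_RECONNECT_BASE_DELAY_MS"]
    attempts = tuning["RTMS_RECONNECT_MAX_ATTEMPTS"]
    # Exponential backoff, doubling the delay on each attempt (2s, 4s, 8s with the defaults).
    return [base * 2**attempt for attempt in range(attempts)]
```

Parsing once at startup surfaces a malformed value immediately rather than in the middle of a reconnect.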

## Notes

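- Choose one credential mode per deployment: either OAuth credentials (`ZOOM_CLIENT_ID` and `ZOOM_CLIENT_SECRET`, plus `ZOOM_ACCOUNT_ID` for S2S OAuth) or Video SDK credentials (`ZOOM_VIDEO_SDK_KEY` and `ZOOM_VIDEO_SDK_SECRET`).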
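
One way to enforce the single-mode rule is a startup check, sketched here. The function name and returned labels are hypothetical, and treating the presence of `ZOOM_ACCOUNT_ID` as the signal for S2S OAuth is an assumption.

```python
import os
from typing import Mapping

OAUTH_KEYS = ("ZOOM_CLIENT_ID", "ZOOM_CLIENT_SECRET")
VIDEO_SDK_KEYS = ("ZOOM_VIDEO_SDK_KEY", "ZOOM_VIDEO_SDK_SECRET")


def detect_credential_mode(env: Mapping[str, str] = os.environ) -> str:
    """Hypothetical helper: return "oauth", "s2s_oauth", or "video_sdk"."""
    wants_oauth = any(env.get(k) for k in OAUTH_KEYS + ("ZOOM_ACCOUNT_ID",))
    wants_video_sdk = any(env.get(k) for k in VIDEO_SDK_KEYS)

    # Both true (mixed credentials) or both false (no credentials) is an error.
    if wants_oauth == wants_video_sdk:
        raise RuntimeError("Configure exactly one mode: OAuth or Video SDK")

    required = OAUTH_KEYS if wants_oauth else VIDEO_SDK_KEYS
    missing = [k for k in required if not env.get(k)]
    if missing:
        raise RuntimeError(f"Missing required keys: {', '.join(missing)}")

    if wants_video_sdk:
        return "video_sdk"
    # Assumption: an account ID indicates Server-to-Server OAuth.
    return "s2s_oauth" if env.get("ZOOM_ACCOUNT_ID") else "oauth"
```

The error messages list key names only, so secret values never reach the logs.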
