# RTMS - Media Types

Audio, video, transcript, chat, and screen share data formats.

## Media Type Bitmask

Use bitwise OR to combine types:

| Type | Value | Event Name | Description |
|------|-------|------------|-------------|
| Audio | 1 | `audio` | Audio samples (PCM when using the L16 codec) |
| Video | 2 | `video` | Video frames (H.264, JPG, or PNG) |
| Screen Share | 4 | `sharescreen` | Shared screen frames, **separate from video!** |
| Transcript | 8 | `transcript` | Real-time speech-to-text |
| Chat | 16 | `chat` | In-meeting chat messages |
| All | 32 | all events | All media types (its own flag; OR-ing the five values above gives 31, not 32) |

**Example**: Audio + Transcript = `1 | 8` = `9`

```javascript
const mediaTypes = RTMSManager.MEDIA.AUDIO | RTMSManager.MEDIA.TRANSCRIPT;  // 9
```
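
To check which events a given mask enables, test each bit with bitwise AND. This is a minimal sketch using the values from the table above; the local `MEDIA` object and `eventsForMask` are hypothetical helpers, not part of the SDK.

```javascript
// Hypothetical local copy of the table values, keyed by event name
const MEDIA = { audio: 1, video: 2, sharescreen: 4, transcript: 8, chat: 16 };
const ALL = 32;

// Hypothetical helper: list the event names a mask enables
function eventsForMask(mask) {
  const names = Object.keys(MEDIA);
  if (mask & ALL) return names;  // 32 is a separate "everything" bit
  return names.filter((name) => (mask & MEDIA[name]) !== 0);
}

console.log(eventsForMask(1 | 8));  // [ 'audio', 'transcript' ]
```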

## Audio

| Property | Options |
|----------|---------|
| Sample Rate | 8kHz (0), **16kHz (1)**, 32kHz (2), 48kHz (3) |
| Codec | **L16/PCM (1)**, G.711 (2), G.722 (3), Opus (4) |
| Channels | **Mono (1)**, Stereo (2) |
| Data Option | **Mixed (1)**, Multi-stream (2) |
| Send Rate | **20ms** (recommended) |

**Important**: Stereo is ONLY supported with Opus codec!
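
Checking this constraint locally catches a bad combination before it is sent. A minimal sketch, assuming the numeric IDs from the table above; `isSupportedAudioCombo` is a hypothetical helper and checks only the stereo rule.

```javascript
const CHANNEL_STEREO = 2;
const CODEC_OPUS = 4;

// Hypothetical helper: false when stereo is paired with a non-Opus codec
function isSupportedAudioCombo({ channel, codec }) {
  return channel !== CHANNEL_STEREO || codec === CODEC_OPUS;
}

console.log(isSupportedAudioCombo({ channel: 2, codec: 1 }));  // false
console.log(isSupportedAudioCombo({ channel: 2, codec: 4 }));  // true
```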

### Audio Configuration Example

```javascript
const audioParams = {
  content_type: 1,  // MEDIA_CONTENT_TYPE_RTP
  sample_rate: 1,   // 16kHz
  channel: 1,       // Mono
  codec: 1,         // L16 (PCM)
  data_opt: 1,      // Mixed stream (all participants)
  send_rate: 20     // 20ms intervals
};
```
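
These settings determine how much PCM data each chunk carries, which helps when sizing buffers. A sketch assuming L16 (2 bytes per sample) and counting sample bytes only, with no packet headers; `pcmBytesPerChunk` is a hypothetical helper.

```javascript
// sample_rate ID -> Hz, from the table above
const SAMPLE_RATE_HZ = [8000, 16000, 32000, 48000];
const BYTES_PER_SAMPLE = 2;  // L16 = 16-bit samples

// Hypothetical helper; assumes the chunk holds raw samples with no headers
function pcmBytesPerChunk({ sample_rate, channel, send_rate }) {
  const samplesPerChannel = (SAMPLE_RATE_HZ[sample_rate] * send_rate) / 1000;
  return samplesPerChannel * channel * BYTES_PER_SAMPLE;
}

// 16kHz x 20ms = 320 samples x 2 bytes
console.log(pcmBytesPerChunk({ sample_rate: 1, channel: 1, send_rate: 20 }));  // 640
```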

### Processing Audio

```javascript
RTMSManager.on('audio', ({ buffer, userName, timestamp }) => {
  // buffer = 16-bit PCM samples (when codec is L16)
  // Send to a transcription service, save to a file, etc.
  transcriptionService.process(buffer);  // placeholder for your own service
});
```
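
Raw PCM has no header, so saving it as a playable file means adding one. A minimal sketch that wraps samples in a 44-byte WAV header, assuming the samples are signed 16-bit little-endian (verify the byte order against your stream); `pcmToWav` is a hypothetical helper.

```javascript
// Hypothetical helper; assumes signed 16-bit little-endian samples
function pcmToWav(pcm, sampleRate = 16000, channels = 1) {
  const blockAlign = channels * 2;                   // bytes per sample frame
  const header = Buffer.alloc(44);
  header.write('RIFF', 0);
  header.writeUInt32LE(36 + pcm.length, 4);          // file size minus 8
  header.write('WAVE', 8);
  header.write('fmt ', 12);
  header.writeUInt32LE(16, 16);                      // fmt chunk size
  header.writeUInt16LE(1, 20);                       // format 1 = PCM
  header.writeUInt16LE(channels, 22);
  header.writeUInt32LE(sampleRate, 24);
  header.writeUInt32LE(sampleRate * blockAlign, 28); // byte rate
  header.writeUInt16LE(blockAlign, 32);
  header.writeUInt16LE(16, 34);                      // bits per sample
  header.write('data', 36);
  header.writeUInt32LE(pcm.length, 40);
  return Buffer.concat([header, pcm]);
}

console.log(pcmToWav(Buffer.alloc(640)).length);  // 684
```

The header stores the total data length, so concatenate the chunks first and call the helper once rather than once per event.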

## Video

| Property | Options |
|----------|---------|
| Codec | **H.264 (7)**, JPG (5), PNG (6) |
| Resolution | SD (1), **HD 720p (2)**, FHD 1080p (3), QHD 2K (4) |
| FPS | 1-30 (typically 25) |
| Data Option | **Single active (3)**, Speaker view (4), Gallery view (5), **Single individual stream** (`VIDEO_SINGLE_INDIVIDUAL_STREAM`, added March 2026) |

**Rule**: Use JPG or PNG when `fps` <= 5; use H.264 when `fps` > 5.
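
Encoded as a function, the rule keeps `codec` and `fps` consistent. A minimal sketch using the codec IDs and FPS range from the table above; `pickVideoCodec` and its `preferPng` parameter are hypothetical.

```javascript
const CODEC = { JPG: 5, PNG: 6, H264: 7 };

// Hypothetical helper: choose a codec ID from the target frame rate
function pickVideoCodec(fps, preferPng = false) {
  if (fps < 1 || fps > 30) throw new RangeError('fps must be between 1 and 30');
  if (fps > 5) return CODEC.H264;
  return preferPng ? CODEC.PNG : CODEC.JPG;
}

console.log(pickVideoCodec(25));  // 7
console.log(pickVideoCodec(5));   // 5
```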

### Video Configuration Example

```javascript
const videoParams = {
  codec: 7,         // H.264
  resolution: 2,    // HD 720p
  fps: 25,
  data_opt: 3       // Single active speaker
};
```

### Single Individual Participant Video

The March 2026 update added a way to select **one participant camera stream at a time**.

Use it when you need:

- per-user vision processing
- a moderator-selected camera feed
- deterministic participant focus instead of active speaker switching

Configuration rules:

- set the video `data_opt` to `VIDEO_SINGLE_INDIVIDUAL_STREAM`
- subscribe to `PARTICIPANT_VIDEO_ON` / `PARTICIPANT_VIDEO_OFF`
- send `VIDEO_SUBSCRIPTION_REQ` with the chosen `user_id`
- a new subscription overrides the previous participant stream

This is not a multi-participant subscription feature. RTMS currently supports only **one** individual participant video stream at a time.
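
The rules above can be sketched as a small state tracker. The class is hypothetical, `sendSubscriptionReq` stands in for whatever sends `VIDEO_SUBSCRIPTION_REQ` in your app, and the choices to refuse camera-off users and to clear the selection on `PARTICIPANT_VIDEO_OFF` are assumptions rather than documented behavior.

```javascript
// Hypothetical tracker for the single individual video stream
class SingleVideoSubscription {
  constructor(sendSubscriptionReq) {
    this.send = sendSubscriptionReq;  // app-provided: sends VIDEO_SUBSCRIPTION_REQ
    this.camerasOn = new Set();
    this.current = null;
  }

  // Call on PARTICIPANT_VIDEO_ON
  onVideoOn(userId) {
    this.camerasOn.add(userId);
  }

  // Call on PARTICIPANT_VIDEO_OFF (assumption: drop the local selection)
  onVideoOff(userId) {
    this.camerasOn.delete(userId);
    if (this.current === userId) this.current = null;
  }

  // Assumption: only subscribe to users whose camera is on
  select(userId) {
    if (!this.camerasOn.has(userId)) return false;
    this.send(userId);
    this.current = userId;  // overrides the previous participant
    return true;
  }
}

const sent = [];
const sub = new SingleVideoSubscription((id) => sent.push(id));
sub.onVideoOn('a');
sub.onVideoOn('b');
sub.select('a');
sub.select('b');
console.log(sub.current);  // b
```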

### Processing Video

```javascript
RTMSManager.on('video', ({ buffer, userName, timestamp }) => {
  // buffer = H.264 NAL units (when codec is 7)
  // Decode with FFmpeg, save to a file, or stream onward
  videoDecoder.decode(buffer);  // placeholder for your own decoder
});
```
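
Splitting the buffer into NAL units lets you find keyframes (IDR, type 5) and parameter sets (SPS 7, PPS 8). A sketch assuming the buffer uses Annex B start codes (`00 00 01` or `00 00 00 01`), which you should confirm for your stream; `splitAnnexB` and `nalType` are hypothetical helpers and the sample bytes are made up.

```javascript
const START_CODE = Buffer.from([0, 0, 1]);

// Hypothetical helper; assumes Annex B framing
function splitAnnexB(buffer) {
  const units = [];
  let pos = buffer.indexOf(START_CODE);
  while (pos !== -1) {
    const begin = pos + START_CODE.length;
    const next = buffer.indexOf(START_CODE, begin);
    let end = next === -1 ? buffer.length : next;
    // Trim trailing zeros, including the extra byte of a 4-byte start code
    while (end > begin && buffer[end - 1] === 0) end--;
    if (end > begin) units.push(buffer.subarray(begin, end));
    pos = next;
  }
  return units;
}

// The low 5 bits of the first byte hold the NAL unit type
const nalType = (unit) => unit[0] & 0x1f;

const sample = Buffer.from([
  0, 0, 0, 1, 0x67, 0x42,  // SPS
  0, 0, 0, 1, 0x68, 0xce,  // PPS
  0, 0, 1, 0x65, 0x88      // IDR slice
]);
console.log(splitAnnexB(sample).map(nalType));  // [ 7, 8, 5 ]
```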

## Screen Share (SEPARATE from Video!)

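Screen share arrives as a **different event** from regular video: `msg_type` 16 for screen share, 15 for video. These are message types, not the bitmask values above (where 16 means Chat).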

| Property | Options |
|----------|---------|
| Codec | **JPG (5)**, PNG (6), H.264 (7) |
| Resolution | SD (1), **HD 720p (2)**, FHD 1080p (3), QHD 2K (4) |
| FPS | **1-5** for static content, 15-30 for animations |
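
If you handle raw media messages yourself, route on `msg_type` so shared screens do not reach the camera pipeline. A minimal sketch, assuming each message is a JSON string with a top-level `msg_type` field; `routeVisualMessage` and the handler map are hypothetical.

```javascript
// msg_type -> event name
const VISUAL_EVENTS = { 15: 'video', 16: 'sharescreen' };

// Hypothetical helper; assumes a JSON message with a top-level msg_type
function routeVisualMessage(raw, handlers) {
  const msg = JSON.parse(raw);
  const event = VISUAL_EVENTS[msg.msg_type];
  if (!event) return null;   // not a video or screen share message
  handlers[event]?.(msg);    // call the handler if one is registered
  return event;
}

console.log(routeVisualMessage('{"msg_type":16}', {}));  // sharescreen
```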

### Screen Share Configuration

```javascript
const deskshareParams = {
  codec: 5,         // JPG (good for static slides)
  resolution: 2,    // HD
  fps: 1            // Low FPS for slides
};
```
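
Animated content needs a higher frame rate than slides. A sketch that switches between the two, assuming the video rule (H.264 above 5 fps) also applies to screen share; `deskshareParamsFor` is a hypothetical helper.

```javascript
// Hypothetical helper; assumes H.264 is the right codec above 5 fps
function deskshareParamsFor(animated) {
  return animated
    ? { codec: 7, resolution: 2, fps: 15 }   // H.264, HD, low end of 15-30
    : { codec: 5, resolution: 2, fps: 1 };   // JPG, HD, static slides
}

console.log(deskshareParamsFor(true).codec);  // 7
```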

### Processing Screen Share

```javascript
RTMSManager.on('sharescreen', ({ buffer, userName, timestamp }) => {
  // buffer = JPG/PNG image or H.264 frame, depending on the configured codec
  saveScreenCapture(buffer);  // placeholder for your own storage logic
});
```
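
When saving captures, the leading bytes identify the format. A minimal sketch that checks the standard JPEG and PNG signatures, assuming image buffers are complete files and anything else is H.264; `captureExtension` is a hypothetical helper.

```javascript
const JPG_MAGIC = Buffer.from([0xff, 0xd8, 0xff]);
const PNG_MAGIC = Buffer.from([0x89, 0x50, 0x4e, 0x47, 0x0d, 0x0a, 0x1a, 0x0a]);

const startsWith = (buf, magic) => buf.subarray(0, magic.length).equals(magic);

// Hypothetical helper; assumes non-image data is H.264
function captureExtension(buffer) {
  if (startsWith(buffer, JPG_MAGIC)) return 'jpg';
  if (startsWith(buffer, PNG_MAGIC)) return 'png';
  return 'h264';
}

console.log(captureExtension(Buffer.from([0xff, 0xd8, 0xff, 0xe0])));  // jpg
```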

## Transcript

| Property | Value |
|----------|-------|
| Format | JSON text |
| Content Type | 5 (MEDIA_CONTENT_TYPE_TEXT) |
| Languages | 36 supported (common IDs listed below) |
| `src_language` | ID of the requested transcription language |
| `enable_lid` | Toggles Language Identification (enabled by default) |

### Language IDs (Common)

| Language | ID |
|----------|-----|
| English | 9 |
| Chinese (Simplified) | 4 |
| Chinese (Traditional) | 5 |
| Japanese | 20 |
| Korean | 21 |
| Spanish | 28 |
| French (France) | 13 |
| German | 14 |

**Tip**: Use `src_language` plus `enable_lid: false` to force a fixed language. Leave `enable_lid` enabled when you want automatic language switching.
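
Both modes can come from one builder. A minimal sketch using the IDs from the table above; `transcriptParams` is a hypothetical helper.

```javascript
const CONTENT_TYPE_TEXT = 5;

// Hypothetical helper: fixed language if `fixed` is true, else automatic
function transcriptParams(languageId, fixed) {
  return { content_type: CONTENT_TYPE_TEXT, src_language: languageId, enable_lid: !fixed };
}

const japaneseOnly = transcriptParams(20, true);  // force Japanese
const autoDetect = transcriptParams(9, false);    // follow language switches
```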

### Transcript Structure

```json
{
  "user_id": "user_id",
  "user_name": "Speaker Name",
  "text": "Transcribed text content",
  "timestamp": 1234567890,
  "is_final": true
}
```
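
The `is_final` flag lets you persist only finalized segments. A sketch over objects shaped like the JSON above, where segments with `is_final: false` are partial transcripts; `finalLines` and the sample data are hypothetical.

```javascript
// Hypothetical helper; keeps only finalized segments
function finalLines(segments) {
  return segments
    .filter((s) => s.is_final)
    .sort((a, b) => a.timestamp - b.timestamp)  // oldest first
    .map((s) => `${s.user_name}: ${s.text}`);
}

const segments = [
  { user_name: 'Ana', text: 'Hel', timestamp: 1, is_final: false },
  { user_name: 'Ana', text: 'Hello team', timestamp: 2, is_final: true }
];
console.log(finalLines(segments));  // [ 'Ana: Hello team' ]
```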

### Processing Transcript

```javascript
RTMSManager.on('transcript', ({ text, userName, timestamp }) => {
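  // text = transcribed speech
  // is_final (true for finalized segments) is in the JSON payload
  // but is not checked here, so every segment is saved
  saveTranscript(userName, text);  // placeholder for your own storage logic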
});
```

## Chat

| Property | Value |
|----------|-------|
| Format | JSON text |
| Content Type | 5 (MEDIA_CONTENT_TYPE_TEXT) |

### Processing Chat

```javascript
RTMSManager.on('chat', ({ text, userName, timestamp }) => {
  console.log(`[Chat] ${userName}: ${text}`);
  saveChatMessage(userName, text);  // placeholder for your own storage logic
});
```
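
One way to store chat is JSON Lines, which keeps one record per line even when a message contains newlines. A minimal sketch using the event fields above; the format choice and `toChatLogLine` are hypothetical.

```javascript
// Hypothetical helper: one JSON record per line
function toChatLogLine({ text, userName, timestamp }) {
  // JSON.stringify escapes newlines inside text, so the record stays on one line
  return JSON.stringify({ timestamp, userName, text }) + '\n';
}

const line = toChatLogLine({ text: 'hi\nthere', userName: 'Ana', timestamp: 1 });
```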

## Complete Media Configuration

```javascript
const mediaParams = {
  audio: {
    content_type: 1,  // RTP
    sample_rate: 1,   // 16kHz
    channel: 1,       // Mono
    codec: 1,         // L16 (PCM)
    data_opt: 1,      // Mixed stream
    send_rate: 20
  },
  video: {
    codec: 7,         // H.264
    resolution: 2,    // HD 720p
    fps: 25,
    data_opt: 3       // Single active speaker
  },
  deskshare: {
    codec: 5,         // JPG
    resolution: 2,    // HD
    fps: 1
  },
  transcript: {
    content_type: 5,  // TEXT
    src_language: 9,  // English
    enable_lid: false
  },
  chat: {
    content_type: 5   // TEXT
  }
};
```
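
Deriving the bitmask from the config keys keeps the two in sync. The config key for screen share is `deskshare`, while its event name is `sharescreen`. A minimal sketch, assuming you want exactly the media types you configured; `maskFromParams` is a hypothetical helper.

```javascript
// Config key -> bitmask value
const PARAM_BITS = { audio: 1, video: 2, deskshare: 4, transcript: 8, chat: 16 };

// Hypothetical helper: OR together the bit for each configured key
function maskFromParams(params) {
  return Object.keys(params).reduce((mask, key) => mask | (PARAM_BITS[key] ?? 0), 0);
}

console.log(maskFromParams({ audio: {}, deskshare: {} }));  // 5
```

With all five keys present the result is `31`, which is a different value from the dedicated All flag (`32`).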

## Resources

- **Data types**: https://developers.zoom.us/docs/rtms/data-types/
- **Media params**: https://developers.zoom.us/docs/rtms/media-parameter-definition/
- **MEDIA_PARAMETERS.md**: https://github.com/zoom/rtms-samples/blob/main/MEDIA_PARAMETERS.md
