# RTMS - Quickstart

Get started with Zoom Realtime Media Streams.

## Prerequisites

1. **Node.js 20.3.0+** (24 LTS recommended)
2. A Zoom General App (for meetings/webinars), a Video SDK App (for Video SDK), or an approved Contact Center / RTMS integration (for Zoom Contact Center Voice)
3. A configured webhook endpoint
4. A server to handle WebSocket connections

## Environment Setup

```bash
# .env file
ZOOM_CLIENT_ID=your_client_id          # From App Credentials
ZOOM_CLIENT_SECRET=your_client_secret  # From App Credentials
ZOOM_SECRET_TOKEN=your_webhook_token   # From Feature → Webhook
```
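
A missing variable tends to surface later as a confusing auth or HMAC error, so it can help to check at startup. A minimal sketch, assuming the three variables above are all required for your app; `missingEnvVars` and `assertEnv` are hypothetical helper names.

```javascript
// Names match the .env file; treating all three as required is an assumption
const REQUIRED_ENV = ['ZOOM_CLIENT_ID', 'ZOOM_CLIENT_SECRET', 'ZOOM_SECRET_TOKEN'];

// Hypothetical helper: lists variables that are unset or empty
function missingEnvVars(env = process.env) {
  return REQUIRED_ENV.filter((name) => !env[name]);
}

// Hypothetical helper: throws if any required variable is missing
function assertEnv(env = process.env) {
  const missing = missingEnvVars(env);
  if (missing.length > 0) {
    throw new Error(`Missing environment variables: ${missing.join(', ')}`);
  }
}
```

Node.js does not read `.env` on its own. Load it first (for example with the `dotenv` package, or `node --env-file=.env` on Node.js 20.6+), then call `assertEnv()` once before starting the server.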

## Option 1: RTMSManager (Recommended)

Clone the official samples and use RTMSManager:

```bash
git clone https://github.com/zoom/rtms-samples.git
cd rtms-samples/boilerplate/working_js
npm install
```

```javascript
import { RTMSManager } from './library/javascript/rtmsManager/RTMSManager.js';
import express from 'express';
import crypto from 'crypto';

const app = express();
app.use(express.json());

// Initialize with credentials (assumes the .env values are loaded into process.env)
await RTMSManager.init({
  credentials: {
    meeting: {
      clientId: process.env.ZOOM_CLIENT_ID,
      clientSecret: process.env.ZOOM_CLIENT_SECRET,
      secretToken: process.env.ZOOM_SECRET_TOKEN,
    }
  },
  // Use bitmask: AUDIO(1) | TRANSCRIPT(8) = 9
  mediaTypes: RTMSManager.MEDIA.AUDIO | RTMSManager.MEDIA.TRANSCRIPT,
  logging: 'info'
});

// Handle media events
RTMSManager.on('audio', ({ buffer, userName }) => {
  console.log(`Audio from ${userName}: ${buffer.length} bytes`);
});

RTMSManager.on('transcript', ({ text, userName }) => {
  console.log(`${userName}: ${text}`);
});

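// Note: mediaTypes above requests only audio and transcript. Add the chat and
// screen share media types to the bitmask so the next two handlers receive data.
RTMSManager.on('chat', ({ text, userName }) => {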
  console.log(`[Chat] ${userName}: ${text}`);
});

RTMSManager.on('sharescreen', ({ buffer, userName }) => {
  console.log(`Screen share from ${userName}`);
});

// CRITICAL: Respond 200 IMMEDIATELY before any processing!
app.post('/webhook', (req, res) => {
  res.status(200).send();  // FIRST!
  
  const { event, payload } = req.body;
  
  // Handle URL validation challenge
  if (event === 'endpoint.url_validation') {
    const hash = crypto
      .createHmac('sha256', process.env.ZOOM_SECRET_TOKEN)
      .update(payload.plainToken)
      .digest('hex');
    return res.json({ plainToken: payload.plainToken, encryptedToken: hash });
  }
  
  // Feed RTMS events to manager
  RTMSManager.handleEvent(event, payload);
});

await RTMSManager.start();
app.listen(3000, () => console.log('RTMS server on port 3000'));
```
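
`mediaTypes` is a bitmask: each media type is a separate bit, combined with `|` and tested with `&`. A minimal sketch using only the two values quoted above (`AUDIO` = 1, `TRANSCRIPT` = 8); the local `MEDIA` object and `hasMedia` are illustrative stand-ins, so use `RTMSManager.MEDIA` in real code.

```javascript
// Illustrative stand-in for RTMSManager.MEDIA (only two flags shown)
const MEDIA = { AUDIO: 1, TRANSCRIPT: 8 };

// OR sets both bits: 0b0001 | 0b1000 = 0b1001
const mediaTypes = MEDIA.AUDIO | MEDIA.TRANSCRIPT;

// Hypothetical helper: true when every bit of `flag` is set in `mask`
function hasMedia(mask, flag) {
  return (mask & flag) === flag;
}

console.log(mediaTypes);                               // 9
console.log(hasMedia(mediaTypes, MEDIA.TRANSCRIPT));   // true
console.log(hasMedia(MEDIA.AUDIO, MEDIA.TRANSCRIPT));  // false
```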

## Option 2: @zoom/rtms SDK

```bash
npm install @zoom/rtms express
```

```javascript
import rtms from "@zoom/rtms";

const RTMS_EVENTS = ["meeting.rtms_started", "webinar.rtms_started", "session.rtms_started"];

rtms.onWebhookEvent(({ event, payload }) => {
  if (!RTMS_EVENTS.includes(event)) return;
  
  const client = new rtms.Client();
  
  client.onAudioData((data, timestamp, metadata) => {
    console.log(`Audio from ${metadata.userName}`);
  });
  
  client.onTranscriptData((data, timestamp, metadata) => {
    console.log(`${metadata.userName}: ${data}`);
  });
  
  client.onChatData((data, timestamp, metadata) => {
    console.log(`[Chat] ${metadata.userName}: ${data}`);
  });
  
  client.onScreenShareData((data, timestamp, metadata) => {
    console.log(`Screen share from ${metadata.userName}`);
  });
  
  // SDK accepts both meeting_uuid and session_id transparently
  client.join(payload);
});
```
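
The example above reacts only to `*.rtms_started`. One way to also clean up on `*.rtms_stopped` is to track one client per stream. This is a sketch under two assumptions to verify against the SDK docs: payloads carry an `rtms_stream_id` field, and the client exposes a `leave()` method. `createRtmsTracker` is a hypothetical helper.

```javascript
// Hypothetical helper: `createClient` builds a client with its handlers attached
function createRtmsTracker(createClient) {
  const clients = new Map();

  function handle({ event, payload }) {
    const id = payload?.rtms_stream_id;  // Assumed field name

    if (event.endsWith('.rtms_started')) {
      if (clients.has(id)) return;       // Ignore a repeated start for the same stream
      const client = createClient();
      clients.set(id, client);
      client.join(payload);
    } else if (event.endsWith('.rtms_stopped')) {
      clients.get(id)?.leave();          // Assumed method name
      clients.delete(id);
    }
  }

  return { handle, clients };
}
```

To wire it up, pass a factory that returns `new rtms.Client()` with its `on*Data` handlers registered, then call `rtms.onWebhookEvent(tracker.handle)`.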

## Zoom App Setup Steps

### For Meetings and Webinars (General App)

1. Go to [marketplace.zoom.us](https://marketplace.zoom.us)
2. Click **Develop** → **Build App**
3. Choose **General App** → **User-Managed**
4. Features → Access → **Enable Event Subscription**
5. Add Events → Search "rtms" → Select the RTMS events:
   - `meeting.rtms_started`
   - `meeting.rtms_stopped`
   - `webinar.rtms_started` (if using webinars)
   - `webinar.rtms_stopped` (if using webinars)
6. Scopes → Add Scopes → Search "rtms" → Add:
   - `meeting:read:meeting_audio`
   - `meeting:read:meeting_video`
   - `meeting:read:meeting_transcript`
   - `meeting:read:meeting_chat`
   - `webinar:read:webinar_audio` (if using webinars)
   - `webinar:read:webinar_video` (if using webinars)
   - `webinar:read:webinar_transcript` (if using webinars)
   - `webinar:read:webinar_chat` (if using webinars)

### For Video SDK (Video SDK App)

1. Go to [marketplace.zoom.us](https://marketplace.zoom.us)
2. Click **Develop** → **Build App**
3. Choose **Video SDK App**
4. Add Events:
   - `session.rtms_started`
   - `session.rtms_stopped`
5. Authenticate with the SDK Key and SDK Secret (not OAuth credentials)
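
If one server receives events from both app types, it has to pick the matching credentials. A minimal sketch that switches on the event prefix; `credentialsFor` is a hypothetical name.

```javascript
// Hypothetical helper: selects credentials from the webhook event name
function credentialsFor(event, env = process.env) {
  // Video SDK events start with "session." and use the SDK Key/Secret
  if (event.startsWith('session.')) {
    return { id: env.ZOOM_VIDEO_SDK_KEY, secret: env.ZOOM_VIDEO_SDK_SECRET };
  }
  // Meeting and webinar events use the General App credentials
  return { id: env.ZOOM_CLIENT_ID, secret: env.ZOOM_CLIENT_SECRET };
}
```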

## How to Start RTMS

RTMS must be started for each meeting, webinar, or session. The options depend on the product:

| Product | How to Start | Webhook Event |
|---------|--------------|---------------|
| Meeting | Zoom client, REST API, Zoom App SDK, or **autostart** (zoom.us settings) | `meeting.rtms_started` |
| Webinar | Zoom client, REST API, Zoom App SDK, or **autostart** (zoom.us settings) | `webinar.rtms_started` |
| Video SDK | Video SDK client or REST API | `session.rtms_started` |
| Zoom Contact Center Voice | Product-specific RTMS/ZCC Voice flow | Product-specific RTMS/ZCC Voice events |
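
The table can be turned into a small lookup for logging or routing. A minimal sketch, assuming meeting and webinar payloads carry `meeting_uuid` and Video SDK payloads carry `session_id`; `describeStart` is a hypothetical helper, and Contact Center Voice is left out because its events are product-specific.

```javascript
// Start events from the table; the idField mapping is an assumption
const START_EVENTS = new Map([
  ['meeting.rtms_started', { product: 'Meeting', idField: 'meeting_uuid' }],
  ['webinar.rtms_started', { product: 'Webinar', idField: 'meeting_uuid' }],
  ['session.rtms_started', { product: 'Video SDK', idField: 'session_id' }],
]);

// Hypothetical helper: returns null for anything that is not a known start event
function describeStart(event, payload) {
  const entry = START_EVENTS.get(event);
  if (!entry) return null;
  return { product: entry.product, id: payload[entry.idField] };
}
```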

> **Webinar note**: Panelists have full audio/video streams. Attendee streams may not be available individually.

> **March 2026 note**:
> - Transcript handshakes now support `src_language` plus `enable_lid`.
> - Media socket keep-alive tolerance is now about **65s**.
> - RTMS supports one selected participant camera stream at a time via `VIDEO_SINGLE_INDIVIDUAL_STREAM` + `VIDEO_SUBSCRIPTION_REQ`.
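
If you manage the media socket yourself, the ~65s tolerance can double as a client-side staleness threshold. A minimal sketch, assuming a socket that stays silent longer than the tolerance should be treated as dead; `createKeepAliveMonitor` is a hypothetical helper, not part of any Zoom library.

```javascript
// Approximate value from the March 2026 note
const KEEP_ALIVE_TOLERANCE_MS = 65_000;

// Hypothetical helper: `now` is injectable so the logic can be tested without timers
function createKeepAliveMonitor(now = Date.now) {
  let lastSeen = now();
  return {
    // Call whenever a message arrives on the media socket
    touch() {
      lastSeen = now();
    },
    // True once the socket has been silent longer than the tolerance
    isStale() {
      return now() - lastSeen > KEEP_ALIVE_TOLERANCE_MS;
    },
  };
}
```

Poll `isStale()` from a `setInterval` and reconnect when it returns `true`.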

## Deployment with Reverse Proxy

When deploying behind nginx with a path prefix (e.g., `/my-app/`):

1. **Socket.IO path must match nginx config**:
```javascript
const socketPath = window.location.pathname.includes('/my-app') 
    ? '/my-app/rtms-socket' 
    : '/rtms-socket';
const socket = io({ path: socketPath });
```

2. **API calls must use relative paths**:
```javascript
const basePath = window.location.pathname.replace(/\/$/, '');
fetch(`${basePath}/api/sessions`);  // NOT fetch('/api/sessions')
```

3. **Nginx WebSocket proxy**:
```nginx
location /my-app/rtms-socket {
    proxy_pass http://YOUR_RTMS_BACKEND_HOST:3000/rtms-socket;
    proxy_http_version 1.1;
    proxy_set_header Upgrade $http_upgrade;
    proxy_set_header Connection "upgrade";
}
```
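
Steps 1 and 2 can share a single prefix check, which also keeps working on nested pages such as `/my-app/dashboard`. A minimal sketch, assuming the prefix is known ahead of time; `resolvePaths` is a hypothetical helper.

```javascript
// Hypothetical helper: derives socket and API paths from the current pathname
function resolvePaths(pathname, prefix = '/my-app') {
  // Match the prefix as a whole segment so /my-application does not count
  const underPrefix = pathname === prefix || pathname.startsWith(`${prefix}/`);
  const base = underPrefix ? prefix : '';
  return {
    socketPath: `${base}/rtms-socket`,
    api: (path) => `${base}${path}`,
  };
}

console.log(resolvePaths('/my-app/dashboard').api('/api/sessions'));  // /my-app/api/sessions
console.log(resolvePaths('/').socketPath);                            // /rtms-socket
```

In the browser, call it as `resolvePaths(window.location.pathname)`.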

## Next Steps

- [Media Types](media-types.md) - All 5 data types (audio, video, transcript, chat, screen share)
- [Connection](connection.md) - WebSocket protocol & message types
- [Webhooks](webhooks.md) - Event subscription details

## Resources

- **RTMS docs**: https://developers.zoom.us/docs/rtms/
- **rtms-samples**: https://github.com/zoom/rtms-samples
