# RTMS - Webhooks

RTMS-related webhook events and configuration.

## CRITICAL: Respond 200 IMMEDIATELY!

**The #1 cause of random disconnects:**

If your webhook handler takes too long to respond, Zoom assumes the delivery failed and retries it. If your handler connects again on the retry, the second connection kicks out the first, because only one connection is allowed per stream.

```javascript
// CORRECT: Respond first, process async
app.post('/webhook', (req, res) => {
  res.status(200).send();  // IMMEDIATELY!
  
  // Then process asynchronously
  handleRTMSEvent(req.body);
});

// WRONG: Processing before responding
app.post('/webhook', async (req, res) => {
  await heavyProcessing(req.body);  // Zoom may retry while waiting!
  res.status(200).send();
});
```
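
A fast response makes retries less likely, but a duplicate delivery can still be ignored defensively. A minimal sketch, assuming a single process and keying on `rtms_stream_id`; `connectOnce`, `releaseStream`, and the `connect` callback are hypothetical names:

```javascript
// Assumption: one process, so an in-memory Set is enough to track streams.
const claimedStreams = new Set();

// Hypothetical helper: runs connect() at most once per claimed stream ID.
async function connectOnce(streamId, connect) {
  if (claimedStreams.has(streamId)) return false;  // Duplicate delivery, skip

  // Claim before the first await so a concurrent retry sees the claim
  claimedStreams.add(streamId);
  try {
    await connect();
    return true;
  } catch (err) {
    claimedStreams.delete(streamId);  // Allow a later retry to connect
    throw err;
  }
}

// Hypothetical helper: call when the stream stops.
function releaseStream(streamId) {
  claimedStreams.delete(streamId);
}
```

With multiple workers, the claim would need to live in a shared store instead of a local `Set`.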

## URL Validation Challenge

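When you configure your webhook URL, Zoom sends an `endpoint.url_validation` challenge. Respond with the original `plainToken` and, as `encryptedToken`, its hex-encoded HMAC-SHA256 hash keyed with your secret token: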

```javascript
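const crypto = require('crypto');
const express = require('express');

const app = express();
app.use(express.json());  // Populates req.body from the JSON payload

app.post('/webhook', (req, res) => {
  const { event, payload } = req.body;

  // Handle URL validation: hash plainToken with the secret token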
  if (event === 'endpoint.url_validation') {
    const hash = crypto
      .createHmac('sha256', process.env.ZOOM_SECRET_TOKEN)
      .update(payload.plainToken)
      .digest('hex');
    
    return res.json({ 
      plainToken: payload.plainToken, 
      encryptedToken: hash 
    });
  }
  
  res.status(200).send();
  // ... handle other events
});
```
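
To check the handler before registering the URL, you can simulate the challenge yourself. A minimal sketch, assuming Node.js 18+ (for the global `fetch`); the helper names are hypothetical, and the random token only stands in for whatever value Zoom sends:

```javascript
const crypto = require('crypto');

// Hypothetical helper: builds a challenge body with a random stand-in token.
function makeChallenge() {
  const plainToken = crypto.randomBytes(16).toString('hex');
  return { event: 'endpoint.url_validation', payload: { plainToken } };
}

// Hypothetical helper: true if the reply echoes the token and hashes it correctly.
function isValidReply(challenge, reply, secretToken) {
  const { plainToken } = challenge.payload;
  const expected = crypto
    .createHmac('sha256', secretToken)
    .update(plainToken)
    .digest('hex');
  return reply.plainToken === plainToken && reply.encryptedToken === expected;
}

// Hypothetical helper: POSTs a challenge to your endpoint and checks the reply.
// Assumption: Node.js 18+ provides the global fetch.
async function checkEndpoint(url, secretToken) {
  const challenge = makeChallenge();
  const res = await fetch(url, {
    method: 'POST',
    headers: { 'Content-Type': 'application/json' },
    body: JSON.stringify(challenge),
  });
  return res.ok && isValidReply(challenge, await res.json(), secretToken);
}
```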

## Events

### meeting.rtms_started

Sent when the RTMS stream for a meeting is ready.

```json
{
  "event": "meeting.rtms_started",
  "payload": {
    "account_id": "account_id",
    "object": {
      "meeting_id": "meeting_id",
      "meeting_uuid": "meeting_uuid",
      "host_id": "host_user_id",
      "rtms_stream_id": "stream_id",
      "server_urls": "wss://rtms-sjc1.zoom.us/...",
      "signature": "auth_signature"
    }
  }
}
```

### meeting.rtms_stopped

Sent when the RTMS stream for a meeting ends.

```json
{
  "event": "meeting.rtms_stopped",
  "payload": {
    "account_id": "account_id",
    "object": {
      "meeting_id": "meeting_id",
      "rtms_stream_id": "stream_id"
    }
  }
}
```

### webinar.rtms_started

Sent when the RTMS stream for a webinar is ready.

```json
{
  "event": "webinar.rtms_started",
  "payload": {
    "account_id": "account_id",
    "object": {
      "meeting_id": "meeting_id",
      "meeting_uuid": "meeting_uuid",
      "host_id": "host_user_id",
      "rtms_stream_id": "stream_id",
      "server_urls": "wss://rtms-sjc1.zoom.us/...",
      "signature": "auth_signature"
    }
  }
}
```

> **Important**: Webinar payloads use `meeting_uuid`, NOT `webinar_uuid`. The signature and connection flow are identical to meetings.

**Webinar-specific considerations:**
- **Panelists**: Full audio/video streams are available for panelists.
- **Attendees**: View-only participants; individual streams may not be available.
- **Practice sessions**: Not documented for RTMS.
- **Q&A/Polls**: Not exposed via RTMS.

### webinar.rtms_stopped

Sent when the RTMS stream for a webinar ends.

```json
{
  "event": "webinar.rtms_stopped",
  "payload": {
    "account_id": "account_id",
    "object": {
      "meeting_id": "meeting_id",
      "rtms_stream_id": "stream_id"
    }
  }
}
```

### session.rtms_started

Sent when the RTMS stream for a Video SDK session is ready.

```json
{
  "event": "session.rtms_started",
  "payload": {
    "account_id": "account_id",
    "object": {
      "session_id": "session_id",
      "rtms_stream_id": "stream_id",
      "server_urls": "wss://rtms-sjc1.zoom.us/...",
      "signature": "auth_signature"
    }
  }
}
```

> **Important**: Video SDK payloads use `session_id` instead of `meeting_uuid`. The HMAC signature must use `session_id` in place of `meeting_uuid`.

**Video SDK-specific considerations:**
- Uses **SDK Key/Secret** (not OAuth Client ID/Secret) for authentication.
- Requires a **Video SDK App** (not a General App) in Zoom Marketplace.
- Once connected, the WebSocket protocol is identical to meetings.
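
The sketch below shows where `session_id` and the SDK Key/Secret take the place of `meeting_uuid` and the OAuth credentials. The comma-joined message format, SHA-256, and hex encoding are assumptions to confirm against the RTMS docs; `generateSignature` and the sample values are hypothetical:

```javascript
const crypto = require('crypto');

// Hypothetical helper.
// Assumption: the signed message is "<key>,<id>,<stream id>", HMAC-SHA256, hex.
function generateSignature(key, secret, id, streamId) {
  return crypto
    .createHmac('sha256', secret)
    .update(`${key},${id},${streamId}`)
    .digest('hex');
}

// Meetings and webinars: OAuth Client ID/Secret with meeting_uuid (placeholders)
const meetingSignature = generateSignature(
  'client_id', 'client_secret', 'meeting_uuid', 'stream_id'
);

// Video SDK: SDK Key/Secret with session_id (placeholders)
const sessionSignature = generateSignature(
  'sdk_key', 'sdk_secret', 'session_id', 'stream_id'
);
```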

### session.rtms_stopped

Sent when the RTMS stream for a Video SDK session ends.

```json
{
  "event": "session.rtms_stopped",
  "payload": {
    "account_id": "account_id",
    "object": {
      "session_id": "session_id",
      "rtms_stream_id": "stream_id"
    }
  }
}
```
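
All six payloads above carry `rtms_stream_id`, so it can pair each stop event with the connection opened by its start event. A minimal sketch, assuming the `payload.object` shape shown above and a hypothetical `connect` callback that returns an object with a `close()` method:

```javascript
// Hypothetical factory. Assumption: connect(object) returns { close() }.
function createDispatcher(connect) {
  const connections = new Map();  // rtms_stream_id -> open connection

  return function dispatch({ event, payload }) {
    const streamId = payload?.object?.rtms_stream_id;
    if (!streamId) return;  // Not an RTMS stream event

    if (event.endsWith('.rtms_started')) {
      // Never open a second connection for the same stream
      if (!connections.has(streamId)) {
        connections.set(streamId, connect(payload.object));
      }
    } else if (event.endsWith('.rtms_stopped')) {
      // The stream may be unknown, e.g. after a process restart
      connections.get(streamId)?.close();
      connections.delete(streamId);
    }
  };
}
```

Matching on the event suffix lets one code path serve `meeting.*`, `webinar.*`, and `session.*` events.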

### Screen Share Events (via msg_type 5)

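These are WebSocket events, not webhook events. Send a subscription message (`msg_type` 5) over the signaling connection to receive `SHARING_START` and `SHARING_STOP` events when participants start or stop screen sharing.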
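
A sketch of building that subscription message. Only `msg_type` 5 comes from this page; the `events`, `event_type`, and `subscribe` fields are assumptions, `buildSubscription` is a hypothetical name, and the numeric codes for `SHARING_START` and `SHARING_STOP` should be taken from the event reference:

```javascript
const SUBSCRIPTION_MSG_TYPE = 5;

// Hypothetical helper: serializes one subscription entry per event code.
// Assumption: the message shape is { msg_type, events: [{ event_type, subscribe }] }.
function buildSubscription(eventTypes, subscribe = true) {
  return JSON.stringify({
    msg_type: SUBSCRIPTION_MSG_TYPE,
    events: eventTypes.map((eventType) => ({ event_type: eventType, subscribe })),
  });
}
```

Pass the two sharing event codes as `eventTypes` and send the resulting string over the open WebSocket.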

## Payload Fields

| Field | Description |
|-------|-------------|
| `rtms_stream_id` | Unique stream identifier |
| `server_urls` | WebSocket signaling server URL |
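| `meeting_uuid` | Unique meeting or webinar identifier (needed for the signature) |
| `session_id` | Video SDK session identifier (replaces `meeting_uuid` in the signature) |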
| `signature` | Pre-computed auth signature (alternative to self-generating) |
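
A minimal sketch of reading these fields from a start event and failing early if one is missing. It assumes the `payload.object` nesting shown in the examples above; `parseStartPayload` and its return keys are hypothetical:

```javascript
// Hypothetical helper. Assumption: fields live under payload.object.
function parseStartPayload(payload) {
  const object = payload?.object ?? {};

  // Meetings and webinars send meeting_uuid; Video SDK sends session_id
  const id = object.meeting_uuid ?? object.session_id;

  if (!id || !object.rtms_stream_id || !object.server_urls) {
    throw new Error('Incomplete RTMS start payload');
  }

  return {
    id,
    streamId: object.rtms_stream_id,
    serverUrl: object.server_urls,
    signature: object.signature ?? null,  // null: generate the signature yourself
  };
}
```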

## Server URL Geo-Routing

Server URLs contain airport/region codes:

| Code | Location |
|------|----------|
| `sjc` | San Jose, California |
| `iad` | Washington, D.C. |
| `sin` | Singapore |
| `fra` | Frankfurt, Germany |
| `syd` | Sydney, Australia |

```javascript
// Extract region from server URL
const hostname = new URL(serverUrl).hostname;  // rtms-sjc1.zoom.us
const region = hostname.split('-')[1].replace(/[0-9]/g, '');  // sjc
```

**Tip**: For production, route webhooks to workers in the same region as the Zoom server.
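
One way to sketch that routing, assuming hostnames follow the `rtms-<code><number>.zoom.us` pattern seen in the examples. The pool names, the default pool, and `pickWorkerPool` are hypothetical:

```javascript
// Hypothetical worker pool names, keyed by the region codes in the table.
const WORKER_POOLS = new Map([
  ['sjc', 'workers-us-west'],
  ['iad', 'workers-us-east'],
  ['sin', 'workers-singapore'],
  ['fra', 'workers-eu-central'],
  ['syd', 'workers-australia'],
]);
const DEFAULT_POOL = 'workers-us-west';  // Hypothetical fallback

// Assumption: hostnames look like rtms-<code><number>.zoom.us
function pickWorkerPool(serverUrl) {
  const { hostname } = new URL(serverUrl);
  const code = /^rtms-([a-z]+)\d*\./.exec(hostname)?.[1];
  return WORKER_POOLS.get(code) ?? DEFAULT_POOL;
}
```

Falling back to a default pool keeps streams from unlisted regions or unexpected hostnames from being dropped.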

## Subscribing to RTMS Events

### In Zoom Marketplace (General App - Meetings and Webinars)

1. Go to your app settings
2. Navigate to **Features** → **Access**
3. Enable **Event Subscription**
4. Click **Add Event Subscription**
5. Enter your webhook endpoint URL
6. Search "rtms" and select:
   - `meeting.rtms_started`
   - `meeting.rtms_stopped`
   - `webinar.rtms_started` (if using webinars)
   - `webinar.rtms_stopped` (if using webinars)
7. Click **Done** then **Save**

### In Zoom Marketplace (Video SDK App)

1. Go to your Video SDK app settings
2. Add an event subscription for:
   - `session.rtms_started`
   - `session.rtms_stopped`

### Required Scopes

**For Meetings** (Features → Scopes → Add Scopes → search "rtms"):

| Scope | Purpose |
|-------|---------|
| `meeting:read:meeting_audio` | Access meeting audio |
| `meeting:read:meeting_video` | Access meeting video |
| `meeting:read:meeting_transcript` | Access transcripts |
| `meeting:read:meeting_chat` | Access chat messages |

**For Webinars** (add these in addition to meeting scopes):

| Scope | Purpose |
|-------|---------|
| `webinar:read:webinar_audio` | Access webinar audio |
| `webinar:read:webinar_video` | Access webinar video |
| `webinar:read:webinar_transcript` | Access webinar transcripts |
| `webinar:read:webinar_chat` | Access webinar chat messages |

**For Video SDK**: Uses SDK Key/Secret credentials instead of OAuth scopes.
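
The meeting and webinar scopes follow one naming pattern, so a startup check can report any that were not granted. A minimal sketch, assuming the granted scopes arrive as a space-separated string; `missingScopes` is a hypothetical name:

```javascript
const MEDIA_TYPES = ['audio', 'video', 'transcript', 'chat'];

// Hypothetical helper. Assumption: granted is a space-separated scope string.
function missingScopes(granted, { webinars = false, media = MEDIA_TYPES } = {}) {
  // Webinar scopes are required in addition to the meeting scopes
  const products = webinars ? ['meeting', 'webinar'] : ['meeting'];
  const required = products.flatMap((product) =>
    media.map((type) => `${product}:read:${product}_${type}`)
  );

  const grantedSet = new Set(granted.split(' '));
  return required.filter((scope) => !grantedSet.has(scope));
}
```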

## Products Supporting RTMS

| Product | Start Event | Stop Event | Payload ID | App Type |
|---------|-------------|------------|------------|----------|
| **Zoom Meetings** | `meeting.rtms_started` | `meeting.rtms_stopped` | `meeting_uuid` | General App |
| **Zoom Webinars** | `webinar.rtms_started` | `webinar.rtms_stopped` | `meeting_uuid` (not `webinar_uuid`!) | General App |
| **Zoom Video SDK** | `session.rtms_started` | `session.rtms_stopped` | `session_id` | Video SDK App |
| Zoom Contact Center | `contactcenter.rtms_*` | `contactcenter.rtms_*` | See Zoom docs | Contact Center App |
| Zoom Phone | `phone.rtms_*` | `phone.rtms_*` | See Zoom docs | General App |
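
The first three rows can be turned into a lookup from event prefix to payload ID and credentials. A minimal sketch; `resolveProduct` is hypothetical, and Contact Center and Phone are left out because their payload IDs are not listed here:

```javascript
// Environment variable names.
const OAUTH_VARS = { key: 'ZOOM_CLIENT_ID', secret: 'ZOOM_CLIENT_SECRET' };
const SDK_VARS = { key: 'ZOOM_VIDEO_SDK_KEY', secret: 'ZOOM_VIDEO_SDK_SECRET' };

// Event prefix -> payload ID field and credential source
const PRODUCTS = new Map([
  ['meeting', { idField: 'meeting_uuid', vars: OAUTH_VARS }],
  ['webinar', { idField: 'meeting_uuid', vars: OAUTH_VARS }],
  ['session', { idField: 'session_id', vars: SDK_VARS }],
]);

// Hypothetical helper: picks the ID field and credentials for an event name.
function resolveProduct(event, env = process.env) {
  const product = PRODUCTS.get(event.split('.')[0]);
  if (!product) throw new Error(`Unsupported RTMS event: ${event}`);

  return {
    idField: product.idField,
    key: env[product.vars.key],
    secret: env[product.vars.secret],
  };
}
```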

> **Key differences**: Meetings and webinars use a General App with OAuth credentials. Video SDK uses a Video SDK App with SDK Key/Secret. Once connected, the WebSocket protocol is identical across all products.

## Resources

- **Event reference**: https://developers.zoom.us/docs/rtms/event-reference/
- **RTMS docs**: https://developers.zoom.us/docs/rtms/
