# Common Issues

Troubleshooting guide for Zoom RTMS.

## Quick Diagnostics

| Symptom | Likely Cause | Solution |
|---------|--------------|----------|
| Connection fails | Invalid signature | Check signature generation |
| Duplicate connections | Slow webhook response | Respond 200 immediately |
| No data received | Wrong media type | Check `media_type` bitmask |
| Connection closes | Missing heartbeat | Reply to `msg_type` 12 with `msg_type` 13 |
| Segmentation fault | Old Node.js | Upgrade to 20.3.0+ |

## Connection Issues

### Webhook Response Timing

**Problem**: Random disconnections, duplicate connections

**Cause**: If your webhook handler takes too long to respond, Zoom retries the webhook. Handling the retry opens a second connection, which disconnects the first (only one connection is allowed per stream).

**Solution**: Respond with HTTP 200 IMMEDIATELY, before any processing:

```javascript
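const express = require('express');

const app = express();
app.use(express.json());  // Required so req.body holds the parsed payload

// CORRECT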
app.post('/webhook', (req, res) => {
  res.status(200).send();  // FIRST!
  
  // Then process asynchronously
  setImmediate(() => {
    handleRTMSEvent(req.body);
  });
});

// WRONG
app.post('/webhook', async (req, res) => {
  await heavyProcessing(req.body);  // Zoom retries while waiting!
  res.status(200).send();
});
```
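
Once the 200 is sent, an error thrown during deferred processing can no longer reach the response and may crash the process if nothing catches it. A minimal sketch of an acknowledge-first handler that also catches those errors, where `createWebhookHandler`, `processEvent`, and `onError` are hypothetical names:

```javascript
// Hypothetical helper: builds an Express-style (req, res) handler.
function createWebhookHandler(processEvent, onError = console.error) {
  return (req, res) => {
    res.status(200).send();  // Acknowledge before doing any work

    setImmediate(async () => {
      try {
        await processEvent(req.body);  // Works for sync and async handlers
      } catch (error) {
        onError(error);  // Response is already sent, so just report it
      }
    });
  };
}

// Usage: app.post('/webhook', createWebhookHandler(handleRTMSEvent));
```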

### Duplicate Connection Prevention

**Problem**: Multiple connections to the same stream

**Solution**: Track active sessions by `rtms_stream_id` and ignore repeated start events:

```javascript
const activeSessions = new Map();

function handleRTMSStarted(payload) {
  const streamId = payload.rtms_stream_id;
  
  if (activeSessions.has(streamId)) {
    console.log('Already connected, ignoring duplicate');
    return;
  }
  
  activeSessions.set(streamId, Date.now());
  connectToRTMS(payload);
}

function handleRTMSStopped(payload) {
  activeSessions.delete(payload.rtms_stream_id);
}
```
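
If `connectToRTMS` fails, the stream ID stays in the map and later start events for that stream are ignored. One possible variant releases the ID on failure. This sketch assumes the connect function throws or rejects when it fails; `createSessionGuard` is a hypothetical name:

```javascript
// Hypothetical helper. Assumes connect() throws or rejects on failure.
function createSessionGuard(connect) {
  const active = new Set();

  return {
    // Resolves true if a connection was made, false for a duplicate event
    async start(payload) {
      const streamId = payload.rtms_stream_id;
      if (active.has(streamId)) return false;

      active.add(streamId);  // Reserve before awaiting so duplicates are rejected
      try {
        await connect(payload);
        return true;
      } catch (error) {
        active.delete(streamId);  // Allow a later event to try again
        throw error;
      }
    },
    stop(payload) {
      active.delete(payload.rtms_stream_id);
    }
  };
}
```

An in-memory set only deduplicates within one process; multiple webhook instances would need a shared store.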

### Invalid Signature

**Problem**: Handshake fails with `status_code` 3

**Cause**: The signature was generated with the wrong inputs, message format, or encoding

**Solution**: Verify the message format and digest encoding:

```javascript
const crypto = require('crypto');

// Message format: "clientId,meetingUuid,streamId"
const message = `${clientId},${meetingUuid},${streamId}`;
const signature = crypto.createHmac('sha256', clientSecret)
  .update(message)
  .digest('hex');
```

**Checklist**:
- [ ] Using correct clientId (not app name)
- [ ] Using correct clientSecret
- [ ] No extra spaces in message
- [ ] Using hex output (not base64)
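
The whitespace and encoding items in the checklist can be enforced in code. A minimal sketch of a `generateSignature` helper that fails fast on missing or padded inputs (for example, a trailing newline in an environment variable); the validation rules are an assumption, not part of the SDK:

```javascript
const crypto = require('crypto');

// Illustrative helper: the input validation is our own assumption.
function generateSignature(clientId, idValue, streamId, clientSecret) {
  const inputs = { clientId, idValue, streamId, clientSecret };
  for (const [name, value] of Object.entries(inputs)) {
    if (typeof value !== 'string' || value === '' || value !== value.trim()) {
      throw new Error(`${name} is missing or has leading/trailing whitespace`);
    }
  }

  // Comma-separated, no spaces; hex digest (64 characters for SHA-256)
  const message = `${clientId},${idValue},${streamId}`;
  return crypto.createHmac('sha256', clientSecret).update(message).digest('hex');
}
```

This cannot detect a wrong but well-formed client ID or secret, so those two items still need a manual check.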

### Connection Timeout

**Problem**: WebSocket connection times out

**Causes**:
- Network issues
- Firewall blocking WebSocket
- Server URL expired

**Solution**:
1. Check network connectivity
2. Ensure firewall allows WSS
3. Use the server URL from the latest webhook payload (don't cache URLs)
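
To separate network or firewall problems from a stale URL, it can help to test plain TCP reachability first. A rough sketch, assuming a `wss://` URL that defaults to port 443; `endpointOf` and `probe` are hypothetical names:

```javascript
const net = require('net');

// Hypothetical helper. Assumes port 443 when the URL has no explicit port.
function endpointOf(serverUrl) {
  const url = new URL(serverUrl);
  return { host: url.hostname, port: Number(url.port) || 443 };
}

// Resolves true if a TCP connection opens before the timeout, else false
function probe(serverUrl, timeoutMs = 5000) {
  return new Promise((resolve) => {
    const socket = net.connect(endpointOf(serverUrl));
    const finish = (reachable) => {
      socket.destroy();
      resolve(reachable);
    };
    socket.setTimeout(timeoutMs, () => finish(false));
    socket.once('connect', () => finish(true));
    socket.once('error', () => finish(false));
  });
}
```

A `false` result points at the network or firewall. A `true` result only proves TCP reachability; a proxy can still block the WebSocket upgrade, and the URL can still be expired.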

## Heartbeat Issues

### Connection Closes Unexpectedly

**Problem**: Connection closes after ~60 seconds (signaling) or ~65 seconds (media)

**Cause**: The app is not responding to heartbeat messages

**Solution**: Respond to `msg_type` 12 with `msg_type` 13, echoing the timestamp:

```javascript
ws.on('message', (data) => {
  const msg = JSON.parse(data);
  
  if (msg.msg_type === 12) {
    ws.send(JSON.stringify({
      msg_type: 13,
      timestamp: msg.timestamp
    }));
  }
});
```

**Timeouts**:
- Signaling: ~60 seconds
- Media: ~65 seconds
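
Both sockets have a timeout, so a common slip is wiring the heartbeat reply to only one of them. A minimal sketch of a reusable handler that also logs how long a socket went without a heartbeat before closing, assuming `ws`-style sockets and JSON messages; `attachHeartbeat` is a hypothetical name:

```javascript
// Hypothetical helper. Assumes a ws-style socket (on/send) and JSON messages.
function attachHeartbeat(ws, label, now = Date.now) {
  let lastSeen = now();  // Attach time until the first heartbeat arrives
  const idleSeconds = () => Math.round((now() - lastSeen) / 1000);

  ws.on('message', (data) => {
    const msg = JSON.parse(data.toString());
    if (msg.msg_type !== 12) return;

    lastSeen = now();
    ws.send(JSON.stringify({ msg_type: 13, timestamp: msg.timestamp }));
  });

  ws.on('close', () => {
    console.warn(`${label} socket closed, ${idleSeconds()}s since last heartbeat`);
  });

  return idleSeconds;
}

// Usage:
// attachHeartbeat(signalingWs, 'signaling');
// attachHeartbeat(mediaWs, 'media');
```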

## Media Data Issues

### No Audio Data

**Causes**:
1. Wrong media_type in handshake
2. No participants speaking
3. Audio not enabled in meeting

**Solution**:
1. Verify `media_type` includes AUDIO (1), or is 32 (all media):
   ```javascript
   media_type: 1  // Just audio
   media_type: 9  // Audio + Transcript
   media_type: 32 // All media
   ```
2. Wait for a participant to speak
3. Check meeting audio settings
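
Building `media_type` from named flags makes a missing bit easier to spot. In this sketch, `TRANSCRIPT = 8` is inferred from 9 meaning audio + transcript, 32 is treated as a standalone "all media" value, and the helper names are hypothetical:

```javascript
// TRANSCRIPT = 8 is inferred from 9 = audio (1) + transcript
const MEDIA = { AUDIO: 1, VIDEO: 2, DESKSHARE: 4, TRANSCRIPT: 8 };
const ALL_MEDIA = 32;

// Hypothetical helper: OR the flags together
function combineMedia(...flags) {
  return flags.reduce((mask, flag) => mask | flag, 0);
}

// Hypothetical helper: 32 has no AUDIO bit set, so it needs its own check
function includesMedia(mediaType, flag) {
  return mediaType === ALL_MEDIA || (mediaType & flag) !== 0;
}

console.log(combineMedia(MEDIA.AUDIO, MEDIA.TRANSCRIPT));   // 9
console.log(includesMedia(MEDIA.TRANSCRIPT, MEDIA.AUDIO));  // false
```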

### No Video Data

**Causes**:
1. Wrong `media_type` in handshake
2. No participant has video enabled
3. Wrong codec for the requested frame rate
4. Individual video mode enabled but no participant subscription sent

**Solution**:
1. Include VIDEO (2) in media_type
2. Use H.264 for fps > 5:
   ```javascript
   video: {
     codec: 7,        // H.264
     resolution: 2,   // HD
     fps: 25          // > 5 requires H.264
   }
   ```
3. If using `VIDEO_SINGLE_INDIVIDUAL_STREAM`, also:
   - Subscribe to `PARTICIPANT_VIDEO_ON` / `PARTICIPANT_VIDEO_OFF`
   - Send `VIDEO_SUBSCRIPTION_REQ` with the `user_id` of a participant whose camera is on
   - Remember that a new request replaces the previous participant stream
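
The configuration-related causes can be checked locally while debugging. A minimal sketch, where `findVideoProblems` and the `individualStream` / `subscriptionSent` flags are hypothetical names for state your app would track:

```javascript
const VIDEO = 2;
const ALL_MEDIA = 32;
const H264 = 7;

// Hypothetical helper: returns a list of likely misconfigurations
function findVideoProblems({ mediaType, video, individualStream, subscriptionSent }) {
  const problems = [];

  if (mediaType !== ALL_MEDIA && (mediaType & VIDEO) === 0) {
    problems.push('media_type does not include VIDEO (2)');
  }
  if (video.fps > 5 && video.codec !== H264) {
    problems.push('fps > 5 requires H.264 (codec 7)');
  }
  if (individualStream && !subscriptionSent) {
    problems.push('individual stream mode needs VIDEO_SUBSCRIPTION_REQ');
  }
  return problems;
}
```

An empty list suggests the configuration is consistent, which leaves disabled cameras as the likely cause.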

### No Screen Share Data

**Problem**: No screen share data arrives even while a share is active

**Cause**: Screen share is a SEPARATE media type from video, so VIDEO (2) alone does not include it

**Solution**: Include DESKSHARE (4) in `media_type`:
```javascript
media_type: 4   // Just screen share
media_type: 5   // Audio + screen share
media_type: 32  // All media
```

### Transcript Language Delay

**Problem**: Noticeable startup delay before transcription stabilizes

**Cause**: Language Identification (LID) is enabled, so RTMS is auto-detecting and auto-switching languages

**Solution**: Set a source language and disable LID when you want a fixed language:
```javascript
transcript: {
  content_type: 5,
  src_language: 9,   // English
  enable_lid: false  // Fixed language, no auto-switch
}
```

**Language IDs**:

| ID | Language |
|----|----------|
| 9 | English |
| 4 | Chinese (Simplified) |
| 20 | Japanese |
| 21 | Korean |
| 28 | Spanish |

See [Data Types](../references/data-types.md#transcript-languages) for the full list.
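
Looking IDs up by name avoids sending an invalid `src_language`. A small sketch covering only the five languages listed here; the short keys (`en`, `zh`, ...) and `fixedLanguageTranscript` are hypothetical:

```javascript
// Keys are hypothetical labels; IDs come from the table in this section
const LANGUAGE_IDS = new Map([
  ['en', 9],
  ['zh', 4],   // Chinese (Simplified)
  ['ja', 20],
  ['ko', 21],
  ['es', 28]
]);

// Hypothetical helper: transcript params with LID disabled
function fixedLanguageTranscript(language) {
  if (!LANGUAGE_IDS.has(language)) {
    throw new Error(`Unknown transcript language: ${language}`);
  }
  return {
    content_type: 5,
    src_language: LANGUAGE_IDS.get(language),
    enable_lid: false
  };
}
```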

### Participant Video Events Arrive But No Video Stream Follows

**Problem**: You receive `PARTICIPANT_VIDEO_ON`, but no actual participant video frames arrive.

**Cause**: Those events only tell you whose camera is currently available. They do not automatically switch the data socket to that participant.

**Solution**:

1. Open the video media socket with `VIDEO_SINGLE_INDIVIDUAL_STREAM`
2. Handle `PARTICIPANT_VIDEO_ON` / `PARTICIPANT_VIDEO_OFF`
3. Choose one `user_id`
4. Send `VIDEO_SUBSCRIPTION_REQ`
5. Wait for `VIDEO_SUBSCRIPTION_RESP`

Also remember:

- Only one participant stream is supported at a time
- A newer subscription overrides the previous participant stream
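
Steps 2 to 4 can be sketched as a small state tracker. The `sendSubscription` callback stands in for whatever code sends `VIDEO_SUBSCRIPTION_REQ`, and the "first camera on, fall back to the next" policy is an assumption; all names are hypothetical:

```javascript
// Hypothetical helper. sendSubscription(userId) should send VIDEO_SUBSCRIPTION_REQ.
function createVideoSubscriber(sendSubscription) {
  const camerasOn = new Set();
  let requested = null;  // Last user_id we asked for (one stream at a time)

  function subscribe(userId) {
    if (!camerasOn.has(userId)) {
      throw new Error(`User ${userId} has no active video`);
    }
    requested = userId;  // Overrides any previous subscription
    sendSubscription(userId);
  }

  return {
    subscribe,
    requested: () => requested,
    onVideoOn(userId) {   // PARTICIPANT_VIDEO_ON
      camerasOn.add(userId);
      if (requested === null) subscribe(userId);
    },
    onVideoOff(userId) {  // PARTICIPANT_VIDEO_OFF
      camerasOn.delete(userId);
      if (userId !== requested) return;

      requested = null;
      const [next] = camerasOn;  // Assumed policy: earliest remaining camera
      if (next !== undefined) subscribe(next);
    }
  };
}
```

The tracker records what was requested; treat the stream as active only after `VIDEO_SUBSCRIPTION_RESP` arrives.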

### Stream Never Closes Cleanly From Backend

**Problem**: Your app finishes processing, but the RTMS stream remains open until external stop events arrive.

**Solution**: Send the graceful-close control message (`STREAM_CLOSE_REQ`) on the signaling socket:

```javascript
signalingWs.send(JSON.stringify({
  msg_type: 21, // STREAM_CLOSE_REQ
  rtms_stream_id: streamId
}));
```

Treat `STREAM_CLOSE_RESP` as acknowledgement, then continue with local cleanup.
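
Cleanup should not hang if the acknowledgement never arrives. A minimal sketch that waits with a timeout, assuming a `ws`-style socket. The numeric `msg_type` of `STREAM_CLOSE_RESP` is not given on this page, so it is passed in as `closeRespType`; `closeStream` and the 5-second default are hypothetical:

```javascript
const STREAM_CLOSE_REQ = 21;

// Hypothetical helper. Resolves true if acknowledged, false on timeout.
// closeRespType must be the msg_type value of STREAM_CLOSE_RESP.
function closeStream(ws, streamId, closeRespType, timeoutMs = 5000) {
  return new Promise((resolve) => {
    const finish = (acknowledged) => {
      clearTimeout(timer);
      ws.off('message', onMessage);
      resolve(acknowledged);
    };
    const onMessage = (data) => {
      if (JSON.parse(data.toString()).msg_type === closeRespType) finish(true);
    };
    const timer = setTimeout(() => finish(false), timeoutMs);

    ws.on('message', onMessage);  // Listen before sending
    ws.send(JSON.stringify({ msg_type: STREAM_CLOSE_REQ, rtms_stream_id: streamId }));
  });
}
```

Run local cleanup in both cases, and log the timeout case for later diagnosis.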

## SDK-Specific Issues

### Segmentation Fault

**Problem**: App crashes with segmentation fault

**Cause**: Node.js version < 20.3.0

**Solution**:
```bash
# Check version
node --version

# Upgrade with nvm
nvm install 24
nvm use 24

# Clear cache and reinstall
npm cache clean --force
rm -rf node_modules package-lock.json
npm install
```
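
A startup check can turn the crash into a readable error. A minimal sketch with hypothetical helper names, meant to run before the SDK is loaded:

```javascript
// Hypothetical helper: numeric major.minor.patch comparison
function meetsMinimum(version, minimum = '20.3.0') {
  const parse = (v) => v.replace(/^v/, '').split('.').map((n) => parseInt(n, 10));
  const actual = parse(version);
  const required = parse(minimum);

  for (let i = 0; i < 3; i++) {
    if (actual[i] !== required[i]) return actual[i] > required[i];
  }
  return true;  // Exactly the minimum version
}

function assertSupportedNode() {
  if (!meetsMinimum(process.version)) {
    throw new Error(`Node.js 20.3.0+ required, found ${process.version}`);
  }
}

// Usage: call assertSupportedNode() before requiring the RTMS SDK
```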

### Audio Metadata Missing userId

**Problem**: `onAudioData` metadata doesn't include the speaker's `userId`

**Cause**: `AUDIO_MIXED_STREAM` combines all audio into one stream, so it is not tied to a single participant

**Solution**: Use `onActiveSpeakerEvent` for speaker identification:
```javascript
client.onActiveSpeakerEvent((timestamp, userId, userName) => {
  console.log(`Current speaker: ${userName}`);
});
```

Or use `AUDIO_MULTI_STREAMS`:
```javascript
client.setAudioParams({
  dataOpt: 2  // Per-participant streams
});
```

### Video Parameters Ignored

**Problem**: `setVideoParams` not taking effect

**Cause**: SDK bug: video params are ignored when they are set after audio params

**Workaround**: Call `setVideoParams` BEFORE `setAudioParams`:
```javascript
// CORRECT ORDER
client.setVideoParams({ codec: 7, fps: 25 });
client.setAudioParams({ codec: 4, sampleRate: 3 });
client.join(payload);
```

### SDK Invalid State

**Problem**: "Invalid status" error on join

**Cause**: The SDK is still cleaning up from the previous session

**Solution**: Retry after a short delay:
```javascript
try {
  client.join(payload);
} catch (error) {
  if (error.message?.includes('Invalid status')) {
    console.warn('SDK cleaning up, retrying in 2s');
    
    setTimeout(() => {
      client.join(payload);
    }, 2000);
  } else {
    throw error;  // Don't swallow unrelated errors
  }
}
```
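
The delayed `join` runs outside the `try` block, so a second failure would go uncaught. A sketch of a bounded retry loop that catches the "Invalid status" error `join` throws; `joinWithRetry` and the three-attempt default are hypothetical:

```javascript
// Hypothetical helper: retries only the "Invalid status" error
async function joinWithRetry(client, payload, { attempts = 3, delayMs = 2000 } = {}) {
  for (let attempt = 1; ; attempt++) {
    try {
      return client.join(payload);
    } catch (error) {
      const retryable = error.message?.includes('Invalid status');
      if (!retryable || attempt >= attempts) throw error;

      console.warn(`SDK cleaning up, retrying in ${delayMs}ms`);
      await new Promise((resolve) => setTimeout(resolve, delayMs));
    }
  }
}
```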

## Platform Issues

### Platform Not Supported

**Problem**: SDK installation fails

**Currently Supported**:
- darwin-arm64 (Apple Silicon)
- linux-x64

**Not Yet Supported**:
- Windows
- darwin-x64 (Intel Mac)
- linux-arm64

**Workaround**: Use the [Manual WebSocket](../examples/manual-websocket.md) implementation.
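
The supported targets match Node's `process.platform` and `process.arch` values, so an app can pick its transport at startup. A minimal sketch; `chooseTransport` and its return labels are hypothetical, and the list needs updating as support changes:

```javascript
// Mirrors the "Currently Supported" list in this section
const SDK_TARGETS = new Set(['darwin-arm64', 'linux-x64']);

// Hypothetical helper: returns which implementation to load
function chooseTransport(platform = process.platform, arch = process.arch) {
  return SDK_TARGETS.has(`${platform}-${arch}`) ? 'sdk' : 'manual-websocket';
}

console.log(chooseTransport('win32', 'x64'));  // manual-websocket
```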

## Status Code Reference

| Code | Name | Description |
|------|------|-------------|
| 0 | STATUS_OK | Success |
| 3 | STATUS_INVALID_SIGNATURE | Invalid signature |
| 8 | STATUS_DUPLICATE_SIGNAL_REQUEST | Already connected (signaling) |
| 16 | STATUS_DUPLICATE_MEDIA_DATA_CONNECTION | Already connected (media) |
| 40 | STATUS_INVALID_RTMS_SESSION_ID | Invalid RTMS session ID |
| 43 | STATUS_INVALID_MEDIA_TRANSCRIPT_SROUCE_LANGUAGE | Invalid transcript source language |

See [Data Types](../references/data-types.md) for the complete list.
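
Mapping `status_code` to a next step makes handshake logs easier to act on. The hints in this sketch are suggestions derived from this guide, not SDK messages, and `describeStatus` is a hypothetical name:

```javascript
// Hints are suggestions, not official SDK messages
const STATUS_HINTS = new Map([
  [0, 'Success'],
  [3, 'Invalid signature: check credentials and message format'],
  [8, 'Signaling already connected: drop this duplicate'],
  [16, 'Media already connected: drop this duplicate'],
  [40, 'Invalid RTMS session ID: check the ID against the webhook payload'],
  [43, 'Invalid transcript source language: check src_language']
]);

// Hypothetical helper: summarizes a handshake response for logging
function describeStatus(msg) {
  const code = msg.status_code;
  return {
    ok: code === 0,
    duplicate: code === 8 || code === 16,
    hint: STATUS_HINTS.get(code) ?? `Unlisted status ${code}: see Data Types`
  };
}
```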

## Product-Specific Issues

### Video SDK Issues

**Problem**: Signature validation fails for Video SDK sessions

**Cause**: Using OAuth Client ID/Secret instead of SDK Key/Secret, or using `meeting_uuid` instead of `session_id`.

**Solution**:
- Video SDK apps use **SDK Key** (as `clientId`) and **SDK Secret** (as `clientSecret`).
- Video SDK webhook payloads contain `session_id`, NOT `meeting_uuid`.
- The HMAC signature must use `session_id`: `HMAC-SHA256(sdkSecret, "sdkKey,sessionId,streamId")`

```javascript
// Extract the correct ID based on product
const idValue = payload.meeting_uuid || payload.session_id;
const signature = generateSignature(clientId, idValue, streamId, clientSecret);
```
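
The credentials have to switch together with the ID. A minimal sketch for an app that handles both products, assuming the presence of `meeting_uuid` or `session_id` identifies the product; `signatureInputs` and the `config` shape are hypothetical:

```javascript
// Hypothetical config shape:
// { oauth: { clientId, clientSecret }, videoSdk: { sdkKey, sdkSecret } }
function signatureInputs(payload, config) {
  if (payload.meeting_uuid) {
    // Meetings and webinars: OAuth credentials + meeting_uuid
    return {
      clientId: config.oauth.clientId,
      clientSecret: config.oauth.clientSecret,
      idValue: payload.meeting_uuid
    };
  }
  if (payload.session_id) {
    // Video SDK: SDK Key/Secret + session_id
    return {
      clientId: config.videoSdk.sdkKey,
      clientSecret: config.videoSdk.sdkSecret,
      idValue: payload.session_id
    };
  }
  throw new Error('Payload has neither meeting_uuid nor session_id');
}
```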

### Webinar Issues

**Problem**: `webinar_uuid` is missing from the payload

**Cause**: The code expects a webinar-specific UUID field that RTMS payloads do not use.

**Solution**: Webinar RTMS payloads still use `meeting_uuid` (NOT `webinar_uuid`). This is a common gotcha. The signature, connection flow, and protocol are identical to meetings.

**Problem**: Missing attendee streams in webinars

**Cause**: Webinar attendees are view-only participants.

**Solution**: Only **panelist** audio/video streams are confirmed to be available via RTMS. Attendee streams may not be available individually. Design your application to work with panelist streams only.

**Problem**: Practice session not triggering RTMS

**Cause**: RTMS support for practice sessions is not documented.

**Solution**: RTMS events are expected when the webinar goes live to attendees, not during practice sessions. Q&A and Polls data are also not exposed via RTMS.

## Getting Help

1. **Developer Forum**: https://devforum.zoom.us/
2. **GitHub Issues**: https://github.com/zoom/rtms/issues
3. **Official Docs**: https://developers.zoom.us/docs/rtms/

## Next Steps

- **[Connection Architecture](../concepts/connection-architecture.md)** - Understand the protocol
- **[Lifecycle Flow](../concepts/lifecycle-flow.md)** - Correct connection sequence
- **[Data Types](../references/data-types.md)** - All status codes and enums
