# Scribe 5-Minute Preflight Runbook

Use this before deep debugging.

## 1) Confirm the Right Product

- File-based or storage-based transcription -> stay on `scribe`.
- Live meeting media stream or botless live transcription -> use `rtms` instead.
- Meeting bot that joins and records before transcription -> record with Meeting SDK Linux first, then pass the recording to `scribe`.

## 2) Confirm Credentials

- The Build-platform issuer credential pair (API key and secret) is available.
- JWT generation uses `HS256` with an expiry of one hour or less.
- The secret stays server-side.
- Reject placeholder values such as `${ZOOM_API_KEY}` and `${ZOOM_API_SECRET}`. They can make a naive health check look configured while every real call still fails.

## 3) Confirm Mode Selection

- **Fast mode** for one short file and immediate JSON response.
- **Batch mode** for many files, long recordings, or archive-style processing.
- **Browser microphone pseudo-streaming** for short repeated chunks uploaded through the async fast-mode wrapper.
- Current fast mode limits from the API spec:
  - maximum file size: `100 MB`
  - maximum duration: `2 hours`
- If fast mode is exposed through a hosted browser UI, prefer an async wrapper so successful transcriptions are not lost to edge/client timeout races:
  - browser uploads once
  - backend returns `202` with a request ID
  - frontend polls for completion
- Observed timing from the hosted sample deployment (observations, not API guarantees):
  - ~17.2 MB MP4 completed in ~26s
  - ~38.6 MB MP4 completed in ~26-37s
  - ~59.2 MB MP4 completed in ~32-34s on the backend
  - some ~59.2 MB requests still surfaced as a frontend `504` even though the backend later completed with `200`
- Recommended starting cadence for browser mic capture, which gives incremental transcript updates without holding one long browser request open:
  - chunk duration: `5 seconds`
  - acceptable range: `5-10 seconds`
  - chunks in flight at once: no more than `2-3`
- For browser mic capture, restart the recorder for each chunk so every uploaded blob is a standalone file.
  Do not assume later chunks from `MediaRecorder.start(timeslice)` are independently transcribable: they are slices of one recording, and individual blobs are not guaranteed to be playable on their own.
- Do not treat browser mic pseudo-streaming as the default production solution for live transcription.
  Prefer `rtms` when the user needs a live-audio product rather than a browser demo.
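
The fast-versus-batch choice can be sketched as a preflight check against the limits above. `choose_mode` is a hypothetical helper.

```python
FAST_MAX_MB = 100                   # 100 MB
FAST_MAX_SECONDS = 2 * 60 * 60      # 2 hours


def choose_mode(files):
    """Hypothetical helper: files is a list of (size_mb, duration_seconds)."""
    if not files:
        raise ValueError("at least one file is required")
    if len(files) > 1:
        return "batch"  # many files belong in batch mode
    size_mb, duration_seconds = files[0]
    if size_mb > FAST_MAX_MB or duration_seconds > FAST_MAX_SECONDS:
        return "batch"  # a single file over either fast mode limit
    return "fast"
```

A file under both limits can still outlast a hosted edge timeout, so a `fast` result does not remove the need for the async wrapper.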
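
One way to shape the backend side of the async wrapper is sketched here, independent of any web framework. `FastModeWrapper`, the injected `transcribe` callable, the `request_id` field, and the `pending` / `completed` / `failed` status values are all hypothetical names for illustration, not part of the Scribe API.

```python
import uuid
from concurrent.futures import ThreadPoolExecutor


class FastModeWrapper:
    """Hypothetical wrapper: accept an upload now, report the result later."""

    def __init__(self, transcribe, max_workers=3):
        # transcribe(audio_bytes) -> dict is assumed to make the blocking fast mode call.
        self._transcribe = transcribe
        self._pool = ThreadPoolExecutor(max_workers=max_workers)
        self._jobs = {}  # request ID -> Future, kept in memory only

    def submit(self, audio):
        """Queue the work and return 202 without waiting for the transcript."""
        request_id = uuid.uuid4().hex
        self._jobs[request_id] = self._pool.submit(self._transcribe, audio)
        return 202, {"request_id": request_id}

    def status(self, request_id):
        """Return (http_status, body) for a polling request."""
        future = self._jobs.get(request_id)
        if future is None:
            return 404, {"status": "unknown"}
        if not future.done():
            return 200, {"status": "pending"}
        error = future.exception()
        if error is not None:
            return 200, {"status": "failed", "error": str(error)}
        return 200, {"status": "completed", "result": future.result()}

    def shutdown(self):
        """Wait for queued work to finish, then release the worker threads."""
        self._pool.shutdown(wait=True)
```

The in-memory job map only suits a single process. A multi-instance deployment would need shared storage and an eviction policy for finished jobs.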
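
To confirm that each mic chunk is a standalone file, the backend can inspect its first bytes before forwarding it. This sketch assumes the browser produces WebM, MP4, or Ogg; `has_container_header` is a hypothetical helper, and a passing result shows only that a header is present, not that the audio is valid.

```python
EBML_MAGIC = b"\x1a\x45\xdf\xa3"  # WebM/Matroska files start with this ID


def has_container_header(chunk):
    """Hypothetical heuristic: does this chunk start like a complete file?"""
    if chunk[:4] == EBML_MAGIC:
        return True
    if chunk[4:8] == b"ftyp":  # MP4: the first box is normally the file-type box
        return True
    if chunk[:4] == b"OggS" and len(chunk) > 5:
        # Every Ogg page starts with "OggS", so also require the
        # beginning-of-stream flag (0x02) in the header-type byte.
        return bool(chunk[5] & 0x02)
    return False
```

Rejecting headerless chunks with a clear error turns a silent empty transcript into a visible recorder bug.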

## 4) Confirm Storage / Webhook Inputs

- Fast mode file URL or upload path resolves.
- Batch input/output URIs are valid.
- AWS credentials or pre-signed URLs are configured correctly for S3 mode.
- Webhook URL is public HTTPS if you expect notifications.
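
Some of these inputs can be screened offline before submitting a job. Both helpers in this sketch are hypothetical, and the checks are syntactic only: they do not resolve DNS or test storage permissions.

```python
import ipaddress
from urllib.parse import urlparse


def looks_like_public_https(url):
    """Hypothetical check: HTTPS scheme and a host that is not obviously private."""
    parsed = urlparse(url)
    host = parsed.hostname
    if parsed.scheme != "https" or not host:
        return False
    if host == "localhost" or host.endswith((".localhost", ".local", ".internal")):
        return False
    try:
        return ipaddress.ip_address(host).is_global  # literal IP address
    except ValueError:
        return "." in host  # hostname: reject bare single-label names


def looks_like_s3_uri(uri):
    """Hypothetical check for an S3 URI in the s3://bucket/key form."""
    parsed = urlparse(uri)
    return parsed.scheme == "s3" and bool(parsed.netloc)
```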

## 5) Confirm Post-Processing Contract

- Decide whether downstream code expects `text_display`, segments, or word-level timings.
- Decide before shipping whether channel separation or diarization is required.

## 6) Quick Probes

- JWT generation works locally.
- `POST /aiservices/scribe/transcribe` succeeds with a known small file.
- For browser-uploaded files, the backend forwards to Zoom as `multipart/form-data`, not as a `data:` URI wrapped in JSON.
- Batch submit returns `201` with `job_id`.
- Webhook signature verification works with the configured secret.
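
The small-file probe can be sketched as a `multipart/form-data` request. The path comes from the list above; the part names `file` and `config` and bearer-token auth match the fast mode Node example, `build_probe_request` is this example's own helper, and `base_url` is `https://api.zoom.us/v2`.

```python
import json
import urllib.request
import uuid


def build_probe_request(base_url, token, filename, content_type, data, config):
    """Hypothetical helper: build (but do not send) the fast mode probe."""
    boundary = uuid.uuid4().hex
    # The form parts are named "config" and "file".
    # filename is assumed to be a safe value with no quotes or newlines.
    head = (
        f"--{boundary}\r\n"
        'Content-Disposition: form-data; name="config"\r\n\r\n'
        f"{json.dumps(config)}\r\n"
        f"--{boundary}\r\n"
        f'Content-Disposition: form-data; name="file"; filename="{filename}"\r\n'
        f"Content-Type: {content_type}\r\n\r\n"
    ).encode("utf-8")
    tail = f"\r\n--{boundary}--\r\n".encode("ascii")

    return urllib.request.Request(
        base_url.rstrip("/") + "/aiservices/scribe/transcribe",
        data=head + data + tail,  # raw file bytes, no base64 data: URI
        method="POST",
        headers={
            "Authorization": f"Bearer {token}",  # the generated JWT
            "Content-Type": f"multipart/form-data; boundary={boundary}",
        },
    )
```

Send the result with `urllib.request.urlopen(request, timeout=120)` and log the status code and body.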
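
Webhook signature verification might look like the following HMAC-SHA256 sketch. The signed message layout (`v0:{timestamp}:{body}`) follows the Zoom webhooks quick start, the `sha256=` signature prefix follows the current Scribe sample pattern, and both function names are hypothetical; confirm the exact headers and format in the Scribe webhook docs.

```python
import hashlib
import hmac


def sign_webhook(secret, timestamp, raw_body, prefix="sha256="):
    """Hypothetical helper. The message is v0:{timestamp}:{body}."""
    message = f"v0:{timestamp}:".encode("utf-8") + raw_body
    digest = hmac.new(secret.encode("utf-8"), message, hashlib.sha256).hexdigest()
    return prefix + digest  # hex digest with the sha256= prefix


def verify_webhook(secret, timestamp, raw_body, received, prefix="sha256="):
    """Compare the expected and received signatures in constant time."""
    expected = sign_webhook(secret, timestamp, raw_body, prefix)
    return hmac.compare_digest(expected.encode("utf-8"), received.encode("utf-8"))
```

Verify against the raw request bytes: parsing and re-serializing the JSON first can change whitespace or key order and break the match.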

## 7) Fast Decision Tree

- `401`/auth failure -> wrong credential pair or expired JWT.
- Fast mode returns a schema error -> wrong request body or config fields.
- Fast mode returns `413 Request Entity Too Large` before the app logs anything -> reverse proxy body-size limit, not Scribe.
- Frontend returns `504` but backend logs later show `200` -> browser/edge timeout race; poll by request ID instead of assuming failure.
- Browser mic feature needs true continuous low-latency media instead of chunked uploads -> switch to `rtms`, not `scribe`.
- Browser mic chunk 1 works but chunk 2 onward is empty -> recorder/container boundary issue; restart the recorder for each chunk.
- Batch jobs queue but never complete -> check storage auth, input/output URIs, and webhook delivery.
- Missing transcripts for some files -> inspect `/jobs/{jobId}/files` before re-submitting the whole batch.
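
For the `504` branch, polling by request ID can be sketched as a loop that treats gateway errors as "not known yet" rather than as failure. `poll_until_done`, the injected `fetch_status` callable, the `status` values, and the default interval and deadline are hypothetical and describe your own backend, not Scribe.

```python
import time

TRANSIENT_CODES = {502, 503, 504}  # gateway errors: the backend may still finish


def poll_until_done(fetch_status, request_id, interval=2.0, deadline=180.0,
                    sleep=time.sleep, clock=time.monotonic):
    """Hypothetical helper: fetch_status(request_id) -> (http_status, body_dict)."""
    start = clock()
    while clock() - start < deadline:
        code, body = fetch_status(request_id)
        # Assumption: terminal states are reported as "completed" or "failed".
        if code == 200 and body.get("status") in ("completed", "failed"):
            return body
        if code != 200 and code not in TRANSIENT_CODES:
            raise RuntimeError(f"unexpected status {code} for {request_id}")
        sleep(interval)
    raise TimeoutError(f"no terminal status for {request_id} within {deadline}s")
```

Polling reuses the original request ID, so a timeout does not trigger a second upload of the same file.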

## 8) Source Checkpoints

### Official docs

- https://developers.zoom.us/docs/ai-services/
- https://developers.zoom.us/docs/ai-services/scribe/
- https://developers.zoom.us/api-hub/ai-services/methods/endpoints.json

### Raw docs in repo tooling output

- `tools/zoom-crawler/raw-docs/developers.zoom.us/docs/ai-services/`
