---
name: scribe
description: "Reference skill for Zoom AI Services Scribe. Use after routing to a transcription workflow when handling uploaded or stored media, Build-platform JWT auth, fast mode transcription, batch jobs, or transcript pipeline design."
user-invocable: false
triggers:
  - "scribe"
  - "ai services scribe"
  - "zoom scribe"
  - "transcribe audio file"
  - "transcribe video file"
  - "batch transcription"
  - "fast mode transcription"
  - "build platform jwt"
---

# Zoom AI Services Scribe

Background reference for Zoom AI Services Scribe, covering:
- synchronous single-file transcription (`POST /aiservices/scribe/transcribe`)
- asynchronous batch jobs (`/aiservices/scribe/jobs*`)
- browser microphone pseudo-streaming via repeated short file uploads
- webhook-driven batch status updates
- Build-platform JWT generation and credential handling

Official docs:
- https://developers.zoom.us/docs/ai-services/
- https://developers.zoom.us/docs/ai-services/scribe/
- https://developers.zoom.us/docs/api/ai-services/
- https://developers.zoom.us/api-hub/ai-services/methods/endpoints.json
- Quickstart sample: https://github.com/zoom/scribe-quickstart/

## Routing Guardrail

- If the user needs **uploaded or stored media transcribed into text**, route here first.
- If the user needs **live meeting media** rather than file uploads or batch jobs, route to [../rtms/SKILL.md](../rtms/SKILL.md).
- If the user needs a **Zoom REST API inventory** for AI Services paths, chain [../rest-api/SKILL.md](../rest-api/SKILL.md).
- If the user needs webhook signature patterns or generic HMAC receiver hardening, optionally chain [../webhooks/SKILL.md](../webhooks/SKILL.md).

## Quick Links

1. [concepts/auth-and-processing-modes.md](concepts/auth-and-processing-modes.md)
2. [scenarios/high-level-scenarios.md](scenarios/high-level-scenarios.md)
3. [examples/fast-mode-node.md](examples/fast-mode-node.md)
4. [examples/batch-webhook-pipeline.md](examples/batch-webhook-pipeline.md)
5. [references/api-reference.md](references/api-reference.md)
6. [references/environment-variables.md](references/environment-variables.md)
7. [references/samples-validation.md](references/samples-validation.md)
8. [references/versioning-and-drift.md](references/versioning-and-drift.md)
9. [troubleshooting/common-drift-and-breaks.md](troubleshooting/common-drift-and-breaks.md)
10. [RUNBOOK.md](RUNBOOK.md)

## Core Workflow

1. Get Build-platform credentials and generate an HS256 JWT.
2. Choose **fast mode** for one short file, or **batch mode** for stored archives and large file sets.
3. Submit the transcription request.
4. For batch jobs, poll job and per-file status, or receive webhook notifications.
5. Persist and post-process transcript JSON.

## Hosted Fast-Mode Guardrail

- The formal fast-mode API limits are `100 MB` and `2 hours`, but hosted browser flows can still time out before the upstream response returns.
- Timings currently observed on the deployed sample:
  - ~17.2 MB MP4 completed in about `26s`
  - ~38.6 MB MP4 completed in about `26-37s`
  - ~59.2 MB MP4 completed in about `32-34s` on the backend
  - some ~59.2 MB browser requests still surfaced as frontend `504` while backend logs later showed `200`
- Treat a frontend `504` paired with a backend `200` as a browser/edge timeout race; it does not by itself mean the transcription failed.
- For hosted UIs, prefer an async request/polling wrapper for fast mode instead of holding the browser open for the full upstream response.
- For larger or less predictable media, prefer batch mode even when the file is still within the formal fast-mode size limit.
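One way to shape the async request/polling wrapper is sketched here: the upload handler returns a local request ID immediately, and the browser polls that ID while the slow upstream call runs in the background. `FastModeJobs`, the status strings, and the injected `transcribe` callable (standing in for the `POST /aiservices/scribe/transcribe` call) are hypothetical names, not part of the Scribe API.

```python
import uuid
from concurrent.futures import ThreadPoolExecutor
from typing import Callable


class FastModeJobs:
    """Hypothetical wrapper that decouples the browser from the upstream wait."""

    def __init__(self, transcribe: Callable[[bytes], dict], max_workers: int = 4):
        # Assumption: `transcribe` performs the synchronous fast-mode request.
        self._transcribe = transcribe
        self._pool = ThreadPoolExecutor(max_workers=max_workers)
        self._jobs = {}  # request ID -> Future, held in memory only

    def submit(self, media: bytes) -> str:
        """Start the upstream call in the background and return at once."""
        request_id = uuid.uuid4().hex
        self._jobs[request_id] = self._pool.submit(self._transcribe, media)
        return request_id

    def poll(self, request_id: str) -> dict:
        """Report state without blocking; status values are illustrative."""
        future = self._jobs.get(request_id)
        if future is None:
            return {"status": "unknown"}
        if not future.done():
            return {"status": "pending"}
        error = future.exception()
        if error is not None:
            return {"status": "failed", "error": str(error)}
        return {"status": "done", "result": future.result()}

    def close(self) -> None:
        """Wait for in-progress calls to finish, then release the workers."""
        self._pool.shutdown(wait=True)
```

Each browser request is now short, and the backend result is the source of truth. The in-memory table only works for a single process; a multi-instance deployment would need shared storage for job state.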

## Browser Microphone Pattern

- `scribe` does not expose a documented real-time streaming API surface.
- For a browser microphone experience, use pseudo-streaming:
  1. capture microphone audio in short chunks
  2. upload each chunk through the async fast-mode wrapper
  3. poll for completion
  4. append chunk transcripts in sequence
- Recommended starting cadence:
  - chunk duration: `5 seconds`
  - acceptable chunk duration range: `5-10 seconds`
  - concurrent in-flight chunk requests: `2-3`
- This is a practical UI pattern for incremental transcript updates, not a substitute for `rtms`.
- Treat it as a fallback demo pattern, not the preferred production architecture: it adds repeated upload overhead, chunk-boundary drift, browser codec/container variability, and transcript stitching complexity.
- If the user asks for actual live stream ingestion, low-latency continuous media, or server-push media transport, route to [../rtms/SKILL.md](../rtms/SKILL.md) instead.
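The tricky part of pseudo-streaming is that chunks can finish out of order. This minimal sketch covers only the coordination logic: it caps in-flight requests and appends transcripts in capture order. Microphone capture is left out, and `transcribe_chunks`, `transcribe_chunk` (upload plus polling for one chunk), `on_text`, and the `[gap]` marker are hypothetical names.

```python
import asyncio
from typing import AsyncIterator, Awaitable, Callable


async def transcribe_chunks(
    chunks: AsyncIterator[bytes],
    transcribe_chunk: Callable[[bytes], Awaitable[str]],
    on_text: Callable[[str], None],
    max_in_flight: int = 3,
) -> None:
    """Hypothetical helper: bounded concurrency with in-order output."""
    slots = asyncio.Semaphore(max_in_flight)
    finished = {}  # chunk index -> text waiting for earlier chunks
    next_index = 0

    async def run(index: int, chunk: bytes) -> None:
        nonlocal next_index
        try:
            # Assumption: this uploads the chunk and polls until text is ready.
            text = await transcribe_chunk(chunk)
        except Exception:
            # Record a placeholder so one failure cannot stall later chunks.
            text = "[gap]"
        finally:
            slots.release()
        finished[index] = text
        # Emit every result that is now contiguous with what was already shown.
        while next_index in finished:
            on_text(finished.pop(next_index))
            next_index += 1

    tasks = []
    index = 0
    async for chunk in chunks:
        await slots.acquire()  # wait here once max_in_flight requests are open
        tasks.append(asyncio.create_task(run(index, chunk)))
        index += 1
    await asyncio.gather(*tasks)
```

The sketch assumes each chunk is a standalone, decodable media file, since each one is uploaded as its own transcription request.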

## Endpoint Surface

| Mode | Method | Path | Use |
|------|--------|------|-----|
| Fast | `POST` | `/aiservices/scribe/transcribe` | Synchronous transcription for one file |
| Batch | `POST` | `/aiservices/scribe/jobs` | Submit asynchronous batch job |
| Batch | `GET` | `/aiservices/scribe/jobs` | List jobs |
| Batch | `GET` | `/aiservices/scribe/jobs/{jobId}` | Inspect job summary/state |
| Batch | `DELETE` | `/aiservices/scribe/jobs/{jobId}` | Cancel queued/processing job |
| Batch | `GET` | `/aiservices/scribe/jobs/{jobId}/files` | Inspect per-file results |
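The two job-inspection endpoints combine into a simple polling loop. The caller passes in the `state` values that mark a finished job. `make_get_json` and `wait_for_job` are hypothetical helpers.

```python
import json
import time
import urllib.request
from typing import Callable, Collection, Tuple
from urllib.parse import quote

BASE_URL = "https://api.zoom.us/v2"


def make_get_json(token: str) -> Callable[[str], dict]:
    """Return a function that GETs a path and decodes the JSON body."""
    def get_json(path: str) -> dict:
        request = urllib.request.Request(
            BASE_URL + path,
            headers={"Authorization": f"Bearer {token}"},
        )
        with urllib.request.urlopen(request, timeout=30) as response:
            return json.load(response)
    return get_json


def wait_for_job(
    job_id: str,
    get_json: Callable[[str], dict],
    terminal_states: Collection[str],
    interval_seconds: float = 5.0,
    max_polls: int = 120,
    sleep: Callable[[float], None] = time.sleep,
) -> Tuple[dict, dict]:
    """Poll the job until it ends, then fetch its per-file results."""
    job_path = "/aiservices/scribe/jobs/" + quote(job_id, safe="")
    for _ in range(max_polls):
        job = get_json(job_path)
        if job.get("state") in terminal_states:
            return job, get_json(job_path + "/files")
        sleep(interval_seconds)
    raise TimeoutError(f"job {job_id} still running after {max_polls} polls")
```

The loop fetches `/files` for every state in `terminal_states`.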

## High-Level Scenarios

- On-demand clip transcription after a user uploads one recording.
- Batch transcription of stored S3 call archives.
- Webhook-driven ETL pipeline that writes transcripts to your database/search index.
- Re-transcription of Zoom-managed recordings after exporting them to your own storage.
- Offline compliance or QA workflows that need timestamps, channel separation, and speaker hints.

## Chaining

- Stored Zoom recordings -> [../rest-api/SKILL.md](../rest-api/SKILL.md) + `scribe`
- Webhook verification hardening -> [../webhooks/SKILL.md](../webhooks/SKILL.md)
- Real-time live transcript/media -> [../rtms/SKILL.md](../rtms/SKILL.md)
- Cross-product routing -> [../general/SKILL.md](../general/SKILL.md)

## Operations

- [RUNBOOK.md](RUNBOOK.md) - 5-minute preflight and debugging checklist.
