# Auth and Processing Modes

## Authentication Model

Scribe uses a Build-platform JWT bearer token.

JWT shape:
- algorithm: `HS256`
- issuer claim (`iss`): Build-platform credential identifier used by the Scribe API
- expiration (`exp`): one hour or less after the issue time (`iat`)

Node example:

```js
import { KJUR } from 'jsrsasign';

export function generateJWT(apiKey, apiSecret) {
  const iat = Math.round(Date.now() / 1000) - 30;
  const exp = iat + 60 * 60;
  return KJUR.jws.JWS.sign(
    'HS256',
    JSON.stringify({ alg: 'HS256', typ: 'JWT' }),
    JSON.stringify({ iss: apiKey, iat, exp }),
    apiSecret,
  );
}
```
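
A minimal sketch for checking a generated token against the JWT shape above and sending it as a bearer token. The helper names `checkScribeJwtShape` and `authHeaders` are hypothetical.

```js
// Hypothetical helper: decodes the token WITHOUT verifying its signature,
// so it is only a local sanity check before sending a request.
function checkScribeJwtShape(token) {
  const [header, payload] = token
    .split('.')
    .slice(0, 2)
    .map((part) => JSON.parse(Buffer.from(part, 'base64url').toString('utf8')));

  const problems = [];
  if (header.alg !== 'HS256') problems.push('alg must be HS256');
  if (!payload.iss) problems.push('iss is missing');
  // The negated comparison also flags a missing `iat` or `exp` (the difference is NaN).
  if (!(payload.exp - payload.iat <= 60 * 60)) {
    problems.push('exp must be at most one hour after iat');
  }
  return problems;
}

// Hypothetical helper: standard bearer-token header.
function authHeaders(token) {
  return { Authorization: `Bearer ${token}` };
}
```

An empty result means the claims match the expected shape. It does not confirm that the secret is correct.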

## Credential Naming Drift

Zoom docs currently use inconsistent labels for these credentials across AI Services pages:
- `API key` / `API secret`
- `SDK key` / `SDK secret`
- `Build platform credentials`

For implementation, treat all of these labels as the same Build-platform issuer/secret pair used to sign the JWT for Scribe requests. Verify the exact labels in the current portal UI before shipping.
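
One way to keep the label drift out of application code is to normalize it once at startup. This is a sketch; the environment variable names and `resolveScribeCredentials` are hypothetical.

```js
// Hypothetical environment variable names, one pair per labeling convention.
const CREDENTIAL_PAIRS = [
  ['ZOOM_API_KEY', 'ZOOM_API_SECRET'],
  ['ZOOM_SDK_KEY', 'ZOOM_SDK_SECRET'],
];

// Hypothetical helper: returns the first complete pair as { issuer, secret }.
function resolveScribeCredentials(env) {
  for (const [keyName, secretName] of CREDENTIAL_PAIRS) {
    // Require both halves from the same pair so a key is never signed with another pair's secret.
    if (env[keyName] && env[secretName]) {
      return { issuer: env[keyName], secret: env[secretName] };
    }
  }
  throw new Error('No complete issuer/secret pair configured');
}
```

Call it with `process.env` on the server and pass `issuer` and `secret` to `generateJWT`.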

## Fast Mode vs Batch Mode

| Mode | Best for | Transport | Result timing |
|------|----------|-----------|---------------|
| Fast mode | One short file, interactive UX | `POST /transcribe` | Immediate synchronous JSON |
| Batch mode | Archives, long media, many files | `POST /jobs` then status/webhook | Asynchronous |

## Fast Mode Request Shape

- required: `file`, `config`
- common config: `language`, `word_time_offsets`, `channel_separation`, `timestamps`, `output_format`, `profanity_filter`, `diarization`
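
A minimal sketch of assembling this request, as a multipart form in which `file` is the uploaded media and `config` is a JSON string. The config values, the file name, and `buildFastModeRequest` are placeholders.

```js
import { readFileSync } from 'node:fs';

// Hypothetical helper: returns arguments for `fetch(url, init)`.
function buildFastModeRequest({ baseUrl, token, file, fileName, config }) {
  if (!file || !config) throw new Error('`file` and `config` are required');
  const form = new FormData();
  form.append('file', file, fileName);
  form.append('config', JSON.stringify(config));
  return {
    url: `${baseUrl}/transcribe`,
    init: {
      method: 'POST',
      headers: {
        Authorization: `Bearer ${token}`,
      },
      body: form,
    },
  };
}

const fastRequest = buildFastModeRequest({
  baseUrl: 'https://api.zoom.us/v2/aiservices/scribe',
  token: '<jwt>',
  file: new Blob([new Uint8Array(readFileSync('clip.wav'))]), // placeholder file
  fileName: 'clip.wav',
  config: { language: 'en-US', word_time_offsets: true, channel_separation: false },
});
```

Send it with `fetch(fastRequest.url, fastRequest.init)` and read the transcript from the JSON response.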

## Batch Mode Request Shape

- required: `input`, `output`, `config`
- input modes: `SINGLE`, `PREFIX`, `MANIFEST`
- storage provider: currently listed in the OpenAPI spec as `S3`
- optional webhook callback: `notifications.webhook_url` + `notifications.secret`
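
A sketch of a `POST /jobs` body built from these fields. The bucket paths and `buildBatchJobBody` are placeholders.

```js
const INPUT_MODES = new Set(['SINGLE', 'PREFIX', 'MANIFEST']);

// Hypothetical helper.
function buildBatchJobBody({ mode, inputUri, outputUri, config, webhookUrl, webhookSecret }) {
  if (!INPUT_MODES.has(mode)) throw new Error(`Unknown input mode: ${mode}`);

  const body = {
    input: { mode, source: 'S3', uri: inputUri },
    output: { destination: 'S3', uri: outputUri },
    config,
  };

  // The webhook is optional; this sketch refuses a URL without a secret.
  if (webhookUrl) {
    if (!webhookSecret) throw new Error('webhookSecret is required with webhookUrl');
    body.notifications = { webhook_url: webhookUrl, secret: webhookSecret };
  }
  return body;
}

const jobBody = buildBatchJobBody({
  mode: 'PREFIX',
  inputUri: 's3://example-bucket/audio/', // placeholder
  outputUri: 's3://example-bucket/transcripts/', // placeholder
  config: { language: 'en-US' },
  webhookUrl: 'https://example.com/scribe/webhook', // placeholder
  webhookSecret: '<secret>',
});
```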

## Operational Choice

Choose fast mode when:
- a user uploads one file
- latency matters more than throughput
- the file is small and short enough to finish within one synchronous request
- you are building pseudo-streaming over short microphone chunks from a browser UI

Choose batch mode when:
- many files must be processed
- transcripts can arrive later
- storage-centric workflows fit better than direct upload
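
These criteria can be sketched as a small routing rule. `chooseMode` and its inputs are illustrative; the two-hour cutoff is the formal fast-mode duration limit.

```js
// Formal fast-mode duration limit: 2 hours.
const FAST_MODE_MAX_SECONDS = 2 * 60 * 60;

// Hypothetical helper: returns 'fast' or 'batch'.
function chooseMode({ fileCount, durationSeconds, userIsWaiting }) {
  if (fileCount > 1) return 'batch'; // many files: throughput matters more
  if (durationSeconds > FAST_MODE_MAX_SECONDS) return 'batch'; // long media
  // One short file: use fast mode only when someone needs the result now.
  return userIsWaiting ? 'fast' : 'batch';
}
```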

## Browser Microphone Pseudo-Streaming

Scribe is file-oriented, so a browser microphone UX should be modeled as repeated short uploads, not a long-lived stream.

Recommended pattern:
1. capture browser microphone audio with `MediaRecorder`
2. flush short chunks to your backend
3. submit each chunk through an async backend wrapper around fast mode that returns a request ID
4. poll for each chunk's result by request ID
5. append transcript chunks in order
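
The capture and ordering steps can be sketched as below; `startChunkedCapture` and `createOrderedAppender` are hypothetical helpers. The sketch restarts `MediaRecorder` for each chunk because blobs produced with `start(timeslice)` are fragments of one recording, and later fragments are not guaranteed to decode as standalone files.

```js
// Hypothetical helper: emits one complete recording per chunk, tagged with a sequence number.
function startChunkedCapture(stream, onChunk, chunkMs = 5000) {
  let seq = 0;
  let active = true;
  let recorder;
  let timer;

  const recordOne = () => {
    recorder = new MediaRecorder(stream);
    recorder.ondataavailable = (event) => {
      // Number only non-empty blobs so the sequence has no gaps.
      if (event.data.size > 0) onChunk(seq++, event.data);
    };
    recorder.onstop = () => {
      clearTimeout(timer);
      if (active && stream.active) recordOne();
    };
    recorder.start();
    timer = setTimeout(() => recorder.stop(), chunkMs);
  };

  recordOne();

  // Returns a function that flushes the current chunk and ends capture.
  return () => {
    active = false;
    clearTimeout(timer);
    if (recorder.state !== 'inactive') recorder.stop();
  };
}

// Hypothetical helper: buffers out-of-order results and appends them in sequence.
function createOrderedAppender(append) {
  const pending = new Map();
  let next = 0;
  return (index, text) => {
    pending.set(index, text);
    while (pending.has(next)) {
      append(pending.get(next));
      pending.delete(next);
      next += 1;
    }
  };
}
```

Deliver an empty string for a failed chunk so later chunks are not blocked. Restarting the recorder can drop a little audio at each boundary.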

Recommended starting values:
- chunk duration: `5 seconds`
- acceptable duration range: `5-10 seconds`
- concurrent in-flight chunks: `2-3`
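
A minimal sketch of enforcing the in-flight cap, assuming each task uploads one chunk and polls until its transcript is ready. `createLimiter` is a hypothetical helper.

```js
// Hypothetical helper: runs at most `maxInFlight` async tasks at once, starting them in FIFO order.
function createLimiter(maxInFlight = 3) {
  let inFlight = 0;
  const queue = [];

  const startNext = () => {
    if (inFlight >= maxInFlight || queue.length === 0) return;
    inFlight += 1;
    const { task, resolve, reject } = queue.shift();
    Promise.resolve()
      .then(task)
      .then(resolve, reject)
      .finally(() => {
        // Free the slot whether the task succeeded or failed.
        inFlight -= 1;
        startNext();
      });
  };

  return (task) =>
    new Promise((resolve, reject) => {
      queue.push({ task, resolve, reject });
      startNext();
    });
}
```

With 5-second chunks and 3 slots, the queue keeps up only while the average upload-to-transcript time stays under 3 × 5 = 15 seconds. Beyond that, the backlog grows.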

Why this works:
- short requests lower the chance of the frontend `504` timeouts seen on longer synchronous requests
- the transcript updates incrementally instead of waiting on one long request

Guardrails:
- this is pseudo-streaming over file uploads, not the preferred production design for live audio capture
- use it only when a lightweight browser demo or rough incremental transcript is acceptable
- avoid it when you need stable low-latency live transcription, lower overhead, or stronger continuity across utterances
- for true live media streams, low-latency server ingest, or continuous in-meeting audio, use `rtms`
