# Batch Job + Webhook Pipeline

Use batch mode to transcribe stored audio archives asynchronously: submit a job, then collect the results by polling or through a webhook.

## Flow

```text
submit batch job
  -> receive job_id
  -> poll /jobs or wait for webhook
  -> inspect /jobs/{jobId}/files
  -> ingest transcript outputs
```

## Submit Example

```bash
curl -X POST https://api.zoom.us/v2/aiservices/scribe/jobs   -H "Authorization: Bearer $TOKEN"   -H "Content-Type: application/json"   -d '{
    "input": {
      "mode": "PREFIX",
      "source": "S3",
      "uri": "s3://example-bucket/audio/",
      "auth": {
        "aws": {
          "access_key_id": "...",
          "secret_access_key": "...",
          "session_token": "..."
        }
      }
    },
    "output": {
      "destination": "S3",
      "uri": "s3://example-bucket/transcripts/",
      "layout": "PREFIX",
      "auth": {
        "aws": {
          "access_key_id": "...",
          "secret_access_key": "...",
          "session_token": "..."
        }
      }
    },
    "config": {
      "language": "en-US",
      "word_time_offsets": true,
      "channel_separation": true
    },
    "notifications": {
      "webhook_url": "https://example.com/webhooks/scribe",
      "secret": "replace-me"
    }
  }'
```
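
The shell does not expand variables inside the single-quoted `-d` body, so real credentials would have to be pasted in literally. One way to avoid that is to build the same payload in code. This is a sketch, assuming Node.js 18+, the standard AWS environment variable names, one set of credentials for both input and output, and a top-level `job_id` in the response. `SCRIBE_WEBHOOK_SECRET`, `buildBatchJob`, and `submitBatchJob` are hypothetical names.

```js
// Hypothetical helper: builds the same request body as the curl call.
function buildBatchJob({ inputUri, outputUri, webhookUrl }, env = process.env) {
  // ASSUMPTION: one set of AWS credentials can read the input and write the output.
  const auth = {
    aws: {
      access_key_id: env.AWS_ACCESS_KEY_ID,
      secret_access_key: env.AWS_SECRET_ACCESS_KEY,
      session_token: env.AWS_SESSION_TOKEN,
    },
  };
  return {
    input: { mode: 'PREFIX', source: 'S3', uri: inputUri, auth },
    output: { destination: 'S3', uri: outputUri, layout: 'PREFIX', auth },
    config: { language: 'en-US', word_time_offsets: true, channel_separation: true },
    // SCRIBE_WEBHOOK_SECRET is a hypothetical variable name.
    notifications: { webhook_url: webhookUrl, secret: env.SCRIBE_WEBHOOK_SECRET },
  };
}

// Hypothetical helper: POSTs the job and returns its ID.
async function submitBatchJob(payload, token, fetchImpl = fetch) {
  const res = await fetchImpl('https://api.zoom.us/v2/aiservices/scribe/jobs', {
    method: 'POST',
    headers: { Authorization: `Bearer ${token}`, 'Content-Type': 'application/json' },
    body: JSON.stringify(payload),
  });
  if (!res.ok) throw new Error(`Submit failed with HTTP ${res.status}`);
  // ASSUMPTION: job_id is a top-level field of the response body.
  const { job_id: jobId } = await res.json();
  return jobId;
}
```

Store the returned ID so that a later poll or webhook can be matched to this job. `JSON.stringify` omits properties whose value is `undefined`, so an unset variable drops its field from the request instead of sending an empty value.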

## Webhook Verification Pattern

```js
import crypto from 'crypto';

function verifyZoomWebhook(rawBody, timestamp, signature, secret) {
  const message = `v0:${timestamp}:${rawBody}`;
  const expected = `sha256=${crypto.createHmac('sha256', secret).update(message).digest('hex')}`;
  return crypto.timingSafeEqual(Buffer.from(signature), Buffer.from(expected));
}
```
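
A valid signature shows that the sender knew the secret, but it does not stop a captured request from being replayed. Because the timestamp is part of the signed message, a handler can also reject old requests. This is a framework-neutral sketch, assuming the headers are named `x-zm-signature` and `x-zm-request-timestamp`, the timestamp is in Unix seconds, and a five-minute window is acceptable. `handleScribeWebhook` and its options are hypothetical.

```js
// Hypothetical handler: checks freshness, then the signature, then parses the body.
// `verify` has the signature (rawBody, timestamp, signature, secret) => boolean.
function handleScribeWebhook({ rawBody, headers }, options) {
  // ASSUMPTION: the 300-second tolerance is illustrative.
  const { secret, verify, nowMs = Date.now(), toleranceSeconds = 300 } = options;

  // ASSUMPTION: header names and a timestamp in Unix seconds.
  const timestamp = headers['x-zm-request-timestamp'];
  const signature = headers['x-zm-signature'];

  // A missing or non-numeric timestamp yields NaN, which fails the comparison.
  const skewSeconds = Math.abs(nowMs / 1000 - Number(timestamp));
  if (!(skewSeconds <= toleranceSeconds)) return { status: 401 };

  // Treat an exception from the verifier the same as a bad signature.
  let valid = false;
  try {
    valid = verify(rawBody, timestamp, signature, secret);
  } catch {
    valid = false;
  }
  if (!valid) return { status: 401 };

  // Parse only after the raw body has been authenticated.
  try {
    return { status: 200, event: JSON.parse(rawBody) };
  } catch {
    return { status: 400 };
  }
}
```

Pass `verifyZoomWebhook` as `verify` and the `notifications.secret` value from the submit request as `secret`. In Express, `express.raw({ type: 'application/json' })` exposes the unparsed body as a `Buffer`, and `req.body.toString('utf8')` turns it into `rawBody`.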
