# Fast Mode Node Example

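A minimal backend proxy for synchronous transcription. It relies on the global `fetch`, `FormData`, and `Blob` APIs (Node.js 18 or later) and reads `ZOOM_API_KEY` and `ZOOM_API_SECRET` from the environment. Add your own `app.listen(...)` call to start the server.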

```js
import express from 'express';
import multer from 'multer';
import { KJUR } from 'jsrsasign';

// Express app setup: JSON body parsing plus in-memory multipart uploads.
const app = express();

// memoryStorage() holds the whole upload in RAM, so cap its size.
// 100 MB is the formal fast-mode API limit.
const MAX_UPLOAD_BYTES = 100 * 1024 * 1024;
const upload = multer({
  storage: multer.memoryStorage(),
  limits: { fileSize: MAX_UPLOAD_BYTES },
});

app.use(express.json());

function generateJWT() {
  const iat = Math.round(Date.now() / 1000) - 30;
  const exp = iat + 60 * 60;
  return KJUR.jws.JWS.sign(
    'HS256',
    JSON.stringify({ alg: 'HS256', typ: 'JWT' }),
    JSON.stringify({ iss: process.env.ZOOM_API_KEY, iat, exp }),
    process.env.ZOOM_API_SECRET,
  );
}

app.post('/transcribe', upload.single('file'), async (req, res) => {
  const token = generateJWT();
  const config = {
    language: req.body.language || 'en-US',
    word_time_offsets: true,
    channel_separation: false,
  };

  let response;
  if (req.file) {
    const form = new FormData();
    form.append('file', new Blob([new Uint8Array(req.file.buffer)]), req.file.originalname);
    form.append('config', JSON.stringify(config));
    response = await fetch('https://api.zoom.us/v2/aiservices/scribe/transcribe', {
      method: 'POST',
      headers: { Authorization: `Bearer ${token}` },
      body: form,
    });
  } else {
    response = await fetch('https://api.zoom.us/v2/aiservices/scribe/transcribe', {
      method: 'POST',
      headers: {
        Authorization: `Bearer ${token}`,
        'Content-Type': 'application/json',
      },
      body: JSON.stringify({
        file: req.body.file,
        config,
      }),
    });
  }

  const text = await response.text();
  res.status(response.status).type('application/json').send(text);
});
```

Use this pattern when either of the following applies:

- The caller uploads a file to your backend, and you forward it as multipart form data.
- The caller already has a media file accessible by URL, and you submit that URL in a JSON request body.
