# Zoom AI Services Scribe API Reference

Canonical sources:
- OpenAPI JSON: https://developers.zoom.us/api-hub/ai-services/methods/endpoints.json
- Docs overview: https://developers.zoom.us/docs/ai-services/scribe/
- Base URL: `https://api.zoom.us/v2`

## Endpoint Inventory

| Method | Endpoint | Summary | Operation ID |
|--------|----------|---------|-------------|
| POST | `/aiservices/scribe/transcribe` | Scribe (Synchronous) | `createFastAsr` |
| POST | `/aiservices/scribe/jobs` | Submit Batch Scribe Job | `submitBatchAsr` |
| GET | `/aiservices/scribe/jobs` | List Batch Jobs | `listBatchJobs` |
| GET | `/aiservices/scribe/jobs/{jobId}` | Get Batch Job Status | `getBatchJobStatus` |
| DELETE | `/aiservices/scribe/jobs/{jobId}` | Cancel Batch Job | `cancelBatchJob` |
| GET | `/aiservices/scribe/jobs/{jobId}/files` | List Batch Job Files | `listBatchJobFiles` |
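
Each endpoint path is appended to the base URL. A minimal sketch of how that combines for `cancelBatchJob`, assuming bearer-token authentication (this reference does not describe the auth scheme). The helper `build_cancel_request` and its `token` parameter are hypothetical names.

```python
from urllib.parse import quote
from urllib.request import Request

BASE_URL = "https://api.zoom.us/v2"


def build_cancel_request(job_id: str, token: str) -> Request:
    """Hypothetical helper: build (but do not send) a cancelBatchJob request."""
    # Percent-encode jobId so reserved characters cannot change the path.
    encoded_id = quote(job_id, safe="")
    url = f"{BASE_URL}/aiservices/scribe/jobs/{encoded_id}"
    # Assumption: the API accepts a bearer token in the Authorization header.
    headers = {"Authorization": f"Bearer {token}"}
    return Request(url, headers=headers, method="DELETE")
```

Pass the returned object to `urllib.request.urlopen` to send it.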

## Request and Response Shapes

### `POST /aiservices/scribe/transcribe`

Required top-level fields:
- `file`
- `config`

Common config fields:
- `language`
- `word_time_offsets`
- `channel_separation`
- `timestamps`
- `output_format`
- `profanity_filter`
- `diarization`

Response keys:
- `request_id`
- `duration_sec`
- `model`
- `result`
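
A minimal sketch of a synchronous request using the fields above. It assumes a JSON body, a `file` value that is a media URL string, boolean config flags, an `en-US` style language code, and bearer-token auth; confirm each against the OpenAPI JSON. `build_transcribe_request` is a hypothetical helper.

```python
import json
from urllib.request import Request

TRANSCRIBE_URL = "https://api.zoom.us/v2/aiservices/scribe/transcribe"


def build_transcribe_request(
    file_url: str, token: str, language: str = "en-US"
) -> Request:
    """Hypothetical helper: build (but do not send) a createFastAsr request."""
    body = {
        "file": file_url,  # Assumption: `file` accepts a media URL string.
        "config": {
            "language": language,  # Assumption: language code format.
            "word_time_offsets": True,  # Assumption: boolean flag.
            "diarization": False,  # Assumption: boolean flag.
        },
    }
    headers = {
        "Authorization": f"Bearer {token}",  # Assumption: bearer auth.
        "Content-Type": "application/json",  # Assumption: JSON body.
    }
    data = json.dumps(body).encode("utf-8")
    return Request(TRANSCRIBE_URL, data=data, headers=headers, method="POST")
```

After sending it with `urllib.request.urlopen`, parse the response and read `result`; logging `request_id` helps correlate calls later.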

### `POST /aiservices/scribe/jobs`

Required top-level fields:
- `input`
- `output`
- `config`

Input subfields:
- `mode` (`SINGLE`, `PREFIX`, `MANIFEST`)
- `source` (`S3` in the current spec)
- `uri`
- `manifest`
- `filters.include_globs`
- `filters.exclude_globs`
- `auth.aws.access_key_id`
- `auth.aws.secret_access_key`
- `auth.aws.session_token`

Output subfields:
- `destination`
- `uri`
- `layout` (`SINGLE`, `PREFIX`, `ADJACENT`)
- `auth.aws.*`

Config subfields:
- `language`
- `word_time_offsets`
- `channel_separation`
- `diarization`
- `profanity_filter`
- `output_format`
- `segmentation_mode`

Optional fields:
- `reference_id`
- `notifications.webhook_url`
- `notifications.secret`

Response keys:
- `job_id`
- `state`
- `submitted_at`
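
The dotted field names above map to nested JSON objects. A minimal sketch of a `PREFIX`-mode request body, assuming `output.destination` accepts `S3` (only `input.source` is confirmed as `S3` here), `s3://` URIs, and an `en-US` style language code. `build_batch_body` and its parameters are hypothetical names.

```python
from typing import Optional


def build_batch_body(
    input_uri: str,
    output_uri: str,
    aws: dict,
    webhook_url: Optional[str] = None,
    webhook_secret: Optional[str] = None,
) -> dict:
    """Hypothetical helper: assemble a submitBatchAsr body in PREFIX mode.

    `aws` holds access_key_id, secret_access_key, and session_token.
    """
    body = {
        "input": {
            "mode": "PREFIX",
            "source": "S3",
            "uri": input_uri,  # Assumption: an s3:// prefix URI.
            "filters": {"include_globs": ["*.wav", "*.mp3"]},  # Example globs.
            "auth": {"aws": dict(aws)},
        },
        "output": {
            "destination": "S3",  # Assumption: mirrors input.source.
            "uri": output_uri,
            "layout": "PREFIX",
            "auth": {"aws": dict(aws)},
        },
        "config": {"language": "en-US"},  # Assumption: language code format.
    }
    # `notifications` is optional, so include it only when a URL is given.
    if webhook_url:
        body["notifications"] = {"webhook_url": webhook_url}
        if webhook_secret:
            body["notifications"]["secret"] = webhook_secret
    return body
```

The body carries AWS credentials, so avoid logging it. Keep the returned `job_id` for the status, files, and cancel endpoints.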

### `GET /aiservices/scribe/jobs`

Query params:
- `state`
- `page_size`
- `next_page_token`

Response keys:
- `jobs`
- `next_page_token`
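
A minimal pagination sketch: feed each response's `next_page_token` into the next request. It assumes an empty or missing token marks the last page. `iter_jobs` and `fetch_json` (an authenticated GET that returns parsed JSON) are hypothetical names.

```python
from typing import Callable, Iterator, Optional
from urllib.parse import urlencode

JOBS_URL = "https://api.zoom.us/v2/aiservices/scribe/jobs"


def iter_jobs(
    fetch_json: Callable[[str], dict],  # Hypothetical authenticated GET helper.
    state: Optional[str] = None,
    page_size: Optional[int] = None,
) -> Iterator[dict]:
    """Yield jobs one at a time, requesting further pages as needed."""
    token = None
    while True:
        params = {}
        if page_size:
            params["page_size"] = page_size
        if state:
            params["state"] = state
        if token:
            params["next_page_token"] = token
        page = fetch_json(f"{JOBS_URL}?{urlencode(params)}")
        yield from page.get("jobs", [])
        token = page.get("next_page_token")
        # Assumption: an empty or missing token means there are no more pages.
        if not token:
            return
```

Because it is a generator, callers that stop early never request the remaining pages.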

### `GET /aiservices/scribe/jobs/{jobId}`

Path params:
- `jobId`

Response keys:
- `job_id`
- `state`
- `submitted_at`
- `summary`
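
One way to use this endpoint is to poll until the job stops changing. This reference does not list the `state` values, so the sketch takes the terminal states from the caller. `wait_for_job`, `fetch_json` (an authenticated GET that returns parsed JSON), and the interval and attempt defaults are hypothetical.

```python
import time
from typing import Callable, Collection
from urllib.parse import quote

JOBS_URL = "https://api.zoom.us/v2/aiservices/scribe/jobs"


def wait_for_job(
    fetch_json: Callable[[str], dict],  # Hypothetical authenticated GET helper.
    job_id: str,
    terminal_states: Collection[str],  # Take these from the OpenAPI spec.
    interval_sec: float = 10.0,  # Arbitrary illustrative default.
    max_attempts: int = 60,  # Arbitrary illustrative default.
) -> dict:
    """Poll getBatchJobStatus until `state` is terminal, then return the job."""
    url = f"{JOBS_URL}/{quote(job_id, safe='')}"
    for attempt in range(max_attempts):
        job = fetch_json(url)
        if job["state"] in terminal_states:
            return job
        # Skip the pause after the final attempt.
        if attempt < max_attempts - 1:
            time.sleep(interval_sec)
    raise TimeoutError(f"job {job_id} not finished after {max_attempts} polls")
```

Setting `notifications.webhook_url` at submission time may avoid polling altogether.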

### `GET /aiservices/scribe/jobs/{jobId}/files`

Path params:
- `jobId`

Query params:
- `page_size`
- `next_page_token`

Response keys:
- `files`
- `next_page_token`
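
A minimal sketch that combines the `jobId` path parameter with token-based paging to collect every file entry for one job. It assumes an empty or missing `next_page_token` marks the last page and omits `page_size` so the server default applies. `list_job_files` and `fetch_json` (an authenticated GET that returns parsed JSON) are hypothetical names.

```python
from typing import Callable
from urllib.parse import quote, urlencode

JOBS_URL = "https://api.zoom.us/v2/aiservices/scribe/jobs"


def list_job_files(fetch_json: Callable[[str], dict], job_id: str) -> list:
    """Hypothetical helper: gather `files` from all listBatchJobFiles pages."""
    base = f"{JOBS_URL}/{quote(job_id, safe='')}/files"
    files = []
    url = base
    while True:
        page = fetch_json(url)
        files.extend(page.get("files", []))
        token = page.get("next_page_token")
        # Assumption: an empty or missing token means there are no more pages.
        if not token:
            return files
        url = base + "?" + urlencode({"next_page_token": token})
```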

## Current Limits and Constraints Observed in Sources

- Maximum file URIs per batch manifest: `1000`.
- Maximum `include_globs` items: `10`.
- Maximum `exclude_globs` items: `10`.
- Audio/media formats named in the docs: `WAV`, `MP3`, `M4A`, `MP4`.
- Batch job rate limit label in the OpenAPI description: `LIGHT`.
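
These limits can be checked on the client before a batch job is submitted. A minimal sketch, assuming `manifest` is a list of URI strings and that a file's extension reflects its format. The format list may not be exhaustive, so the hypothetical `check_batch_input` helper reports issues instead of raising.

```python
from pathlib import PurePosixPath

MAX_MANIFEST_URIS = 1000
MAX_GLOBS = 10
DOCUMENTED_FORMATS = {"wav", "mp3", "m4a", "mp4"}


def check_batch_input(batch_input: dict) -> list:
    """Hypothetical helper: return messages for limits `input` appears to break."""
    issues = []
    # Assumption: `manifest` is a list of file URI strings.
    manifest = batch_input.get("manifest") or []
    if len(manifest) > MAX_MANIFEST_URIS:
        issues.append(f"manifest has {len(manifest)} URIs (max {MAX_MANIFEST_URIS})")
    filters = batch_input.get("filters") or {}
    for key in ("include_globs", "exclude_globs"):
        count = len(filters.get(key) or [])
        if count > MAX_GLOBS:
            issues.append(f"{key} has {count} items (max {MAX_GLOBS})")
    for uri in manifest:
        # Assumption: the extension identifies the media format.
        extension = PurePosixPath(uri).suffix.lstrip(".").lower()
        if extension not in DOCUMENTED_FORMATS:
            issues.append(f"format not named in the docs: {uri}")
    return issues
```

An empty list means no documented limit was exceeded; the server may still enforce rules not listed here.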
