# Environment Variables

## Required for JWT Auth

| Variable | Required | Description |
|----------|----------|-------------|
| `ZOOM_API_KEY` | Yes | Build-platform issuer key used in the JWT `iss` claim |
| `ZOOM_API_SECRET` | Yes | Build-platform signing secret for `HS256` JWT generation |

Do not treat shell placeholders such as `${ZOOM_API_KEY}` as valid configured values. A literal placeholder means the variable was never expanded, so handle it as missing.
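
A minimal sketch of how these two variables could fit together: reject missing or placeholder values, put the key in `iss`, and sign with `HS256`. The helper names (`require_env`, `b64url`, `build_jwt`) are hypothetical, and the `iat` and `exp` claims and the one-hour lifetime are assumptions to check against Zoom's requirements.

```python
import base64
import hashlib
import hmac
import json
import os
import re
import time

# Matches a value that is only an unexpanded placeholder, such as ${ZOOM_API_KEY}.
PLACEHOLDER = re.compile(r"\$\{[A-Za-z_][A-Za-z0-9_]*\}")


def require_env(name, env=None):
    """Hypothetical helper: return a configured value, or raise if it is unusable."""
    env = os.environ if env is None else env
    value = env.get(name, "").strip()
    if not value or PLACEHOLDER.fullmatch(value):
        raise RuntimeError(f"{name} is missing or is an unexpanded placeholder")
    return value


def b64url(data):
    """Hypothetical helper: base64url without padding, as JWT segments require."""
    return base64.urlsafe_b64encode(data).rstrip(b"=").decode("ascii")


def build_jwt(env=None, now=None, ttl_seconds=3600):
    """Hypothetical helper: build an HS256 JWT from the two Zoom variables."""
    key = require_env("ZOOM_API_KEY", env)
    secret = require_env("ZOOM_API_SECRET", env)
    issued_at = int(time.time()) if now is None else now

    header = {"alg": "HS256", "typ": "JWT"}
    # Assumption: iat, exp, and the one-hour default lifetime are illustrative.
    payload = {"iss": key, "iat": issued_at, "exp": issued_at + ttl_seconds}

    # The signature covers "<encoded header>.<encoded payload>".
    signing_input = ".".join(
        b64url(json.dumps(part, separators=(",", ":")).encode("utf-8"))
        for part in (header, payload)
    )
    signature = hmac.new(
        secret.encode("utf-8"), signing_input.encode("ascii"), hashlib.sha256
    ).digest()
    return f"{signing_input}.{b64url(signature)}"
```

Failing early on a placeholder gives a clear local error instead of a token signed with the wrong secret.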

## Common App Variables

| Variable | Required | Description |
|----------|----------|-------------|
| `PORT` | No | Local server port |
| `LANGUAGE` | No | Default language code such as `en-US` |
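
Both variables are optional, so the app needs fallbacks. One possible way to read them is sketched here; the `load_app_config` name, the default port `3000`, and the use of `en-US` as the fallback are assumptions.

```python
import os


def load_app_config(env=None):
    """Hypothetical helper: read the optional app variables with fallbacks."""
    env = os.environ if env is None else env

    # Assumption: 3000 is an illustrative default port.
    raw_port = env.get("PORT", "").strip() or "3000"
    port = int(raw_port)  # Raises ValueError if PORT is not an integer.
    if not 1 <= port <= 65535:
        raise ValueError(f"PORT must be between 1 and 65535, got {port}")

    # Assumption: fall back to en-US when LANGUAGE is unset or empty.
    language = env.get("LANGUAGE", "").strip() or "en-US"
    return {"port": port, "language": language}
```

GNU gettext also reads a variable named `LANGUAGE`, so a value inherited from the shell may not be the code you intended; setting it explicitly avoids that.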

## Batch / S3 Variables

| Variable | Required for batch | Description |
|----------|--------------------|-------------|
| `S3_INPUT_URI` | Usually | Input prefix or file URI |
| `S3_OUTPUT_URI` | Usually | Output transcript destination |
| `AWS_ACCESS_KEY_ID` | If not using pre-signed access | AWS credential |
| `AWS_SECRET_ACCESS_KEY` | If not using pre-signed access | AWS credential |
| `AWS_SESSION_TOKEN` | Often | Temporary credential token |
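
The conditional requirements in this table can be turned into a preflight check before submitting a batch job. In this sketch, the `check_batch_env` name and the `presigned` flag are hypothetical, and treating missing S3 URIs as warnings rather than errors is an assumption. The session token check relies on AWS issuing temporary access key IDs with the `ASIA` prefix.

```python
import os


def check_batch_env(env=None, presigned=False):
    """Hypothetical helper: return (errors, warnings) for the batch variables."""
    env = os.environ if env is None else env
    errors, warnings = [], []

    # Assumption: the URIs are usually needed, so a gap is only a warning.
    for name in ("S3_INPUT_URI", "S3_OUTPUT_URI"):
        if not env.get(name):
            warnings.append(f"{name} is not set")

    # The key pair is needed only when pre-signed access is not in use.
    if not presigned:
        for name in ("AWS_ACCESS_KEY_ID", "AWS_SECRET_ACCESS_KEY"):
            if not env.get(name):
                errors.append(f"{name} is required without pre-signed access")

        # Temporary key IDs start with ASIA and need their session token.
        is_temporary = env.get("AWS_ACCESS_KEY_ID", "").startswith("ASIA")
        if is_temporary and not env.get("AWS_SESSION_TOKEN"):
            errors.append("AWS_SESSION_TOKEN is required with temporary credentials")

    return errors, warnings
```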

## Webhook Variables

| Variable | Required | Description |
|----------|----------|-------------|
| `WEBHOOK_URL` | No | Public HTTPS callback for batch notifications |
| `WEBHOOK_SECRET` | No, but recommended | HMAC secret used to verify Zoom callback signatures |
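
A rough sketch of how `WEBHOOK_SECRET` might be used to check a callback. The `verify_signature` name is hypothetical. In the plugin's REST API webhook example, the signed message is `v0:{timestamp}:{body}`, with the timestamp taken from the `x-zm-request-timestamp` header, and the `x-zm-signature` header carries its HMAC-SHA256 hex digest with a `v0=` prefix. The function takes the signed message and the prefix as arguments.

```python
import hashlib
import hmac


def verify_signature(secret, signed_message, received_signature, prefix):
    """Hypothetical helper: compare a received signature with a locally computed HMAC."""
    # HMAC-SHA256 hex digest, with the signature prefix prepended.
    expected = prefix + hmac.new(
        secret.encode("utf-8"), signed_message, hashlib.sha256
    ).hexdigest()

    # compare_digest avoids short-circuiting on the first mismatched byte.
    return hmac.compare_digest(
        expected.encode("ascii"), received_signature.encode("utf-8")
    )
```

Build `signed_message` from the raw request bytes rather than re-serialized JSON, since any change in whitespace or key order changes the digest.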

## Where to Find These Values

- Build-platform credentials: the Build app credential page in the Zoom developer portal.
- S3 URIs: the bucket and prefix layout you choose for batch input and output.
- AWS credentials: IAM access keys, or temporary credentials issued by STS.
- Webhook URL: a public HTTPS endpoint you control.
