# Samples Validation

Validated against:
- https://github.com/zoom/scribe-quickstart/
- official docs pages under `docs/ai-services/`
- AI Services OpenAPI inventory at `api-hub/ai-services/methods/endpoints.json`
- Zoom blog posts (for context):
  - `introducing-zoom-ai-services`
  - `voice-insights-modernize-customer-support-with-scribe`

## What the official quickstart confirms

- A Node/Express proxy architecture is a valid implementation model.
- Fast mode can be proxied by accepting multipart uploads on your server, even though the docs show JSON examples.
- Batch mode commonly involves injecting AWS credentials into request payloads.
- Webhook verification uses the `x-zm-signature` and `x-zm-request-timestamp` headers, with an HMAC-SHA256 signature that carries a `sha256=` prefix.
- The quickstart uses `ZOOM_API_KEY` / `ZOOM_API_SECRET` naming.
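
A minimal sketch of the webhook check, using only the header names, HMAC-SHA256, and `sha256=` prefix listed above. The rest is assumed: the `v0:{timestamp}:{rawBody}` message layout, the hex digest, a timestamp in Unix seconds, the 300-second tolerance, and all function names. Confirm these against the quickstart and AI Services docs before relying on them.

```javascript
const { createHmac, timingSafeEqual } = require('node:crypto');

// ASSUMPTION: tolerance for clock skew and replay protection.
const MAX_SKEW_SECONDS = 300;

// Hypothetical helper. ASSUMPTION: message layout and hex digest encoding.
function signWebhook(secret, timestamp, rawBody) {
  const message = `v0:${timestamp}:${rawBody}`;
  const digest = createHmac('sha256', secret).update(message).digest('hex');
  return `sha256=${digest}`;
}

// Hypothetical helper. `rawBody` is the unparsed request body as a string.
function verifyWebhook(headers, rawBody, secret, nowSeconds = Math.floor(Date.now() / 1000)) {
  const signature = headers['x-zm-signature'];
  const timestamp = headers['x-zm-request-timestamp'];
  if (typeof signature !== 'string' || typeof timestamp !== 'string') return false;

  // ASSUMPTION: the timestamp is in Unix seconds. A non-numeric value yields NaN and is rejected.
  const age = Math.abs(nowSeconds - Number(timestamp));
  if (!(age <= MAX_SKEW_SECONDS)) return false;

  const expected = Buffer.from(signWebhook(secret, timestamp, rawBody));
  const received = Buffer.from(signature);
  // timingSafeEqual throws on unequal lengths, so compare lengths first.
  return expected.length === received.length && timingSafeEqual(expected, received);
}
```

Verify against the raw body rather than re-serialized JSON, since a change in whitespace or key order changes the HMAC.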

## Useful implementation details from the sample

- `multer` memory storage is enough for a small fast-mode demo.
- Batch helper routes are naturally expressed as:
  - `POST /batch/jobs`
  - `GET /batch/jobs`
  - `GET /batch/jobs/:jobId`
  - `GET /batch/jobs/:jobId/files`
  - `DELETE /batch/jobs/:jobId`
- It is practical to keep one `generateJWT()` helper and inject the bearer token per request.
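
A rough sketch of how the five batch routes and a single `generateJWT()` helper could fit together; it is not the quickstart's code. The HS256 algorithm, the `iss` / `iat` / `exp` claims, and the one-hour lifetime are assumptions. `registerBatchRoutes` and `callUpstream` are hypothetical names, and `callUpstream` is where you would map each route to the real endpoint from the API Hub inventory.

```javascript
const { createHmac } = require('node:crypto');

const encodeSegment = (obj) => Buffer.from(JSON.stringify(obj)).toString('base64url');

// ASSUMPTION: HS256 token with the API key as issuer and a one-hour lifetime.
function generateJWT(
  apiKey = process.env.ZOOM_API_KEY,
  apiSecret = process.env.ZOOM_API_SECRET,
  now = Math.floor(Date.now() / 1000),
) {
  const header = encodeSegment({ alg: 'HS256', typ: 'JWT' });
  const payload = encodeSegment({ iss: apiKey, iat: now, exp: now + 3600 });
  const signature = createHmac('sha256', apiSecret)
    .update(`${header}.${payload}`)
    .digest('base64url');
  return `${header}.${payload}.${signature}`;
}

const BATCH_ROUTES = [
  ['post', '/batch/jobs'],
  ['get', '/batch/jobs'],
  ['get', '/batch/jobs/:jobId'],
  ['get', '/batch/jobs/:jobId/files'],
  ['delete', '/batch/jobs/:jobId'],
];

// Hypothetical helper. `app` is an Express app; `callUpstream` is a hypothetical
// async function you supply that resolves to { status, body }.
function registerBatchRoutes(app, callUpstream) {
  for (const [method, path] of BATCH_ROUTES) {
    app[method](path, async (req, res, next) => {
      try {
        const result = await callUpstream({
          method,
          path,
          params: req.params,
          query: req.query,
          body: req.body,
          // A fresh bearer token is minted for every proxied request.
          headers: { Authorization: `Bearer ${generateJWT()}` },
        });
        res.status(result.status).json(result.body);
      } catch (err) {
        next(err); // Hand failures to the Express error middleware.
      }
    });
  }
}
```

Minting the token inside the handler keeps the API secret on the server and avoids reusing a token past its expiry.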

## Caveats from the sample

- It assumes Node `>=24`, which is stricter than many deployment environments actually need. Verify your runtime before copying that constraint unchanged.
- It uses environment-injected AWS credentials. Production pipelines may prefer to use only pre-signed URLs or short-lived STS credentials.
- The sample is an app demo, not a complete production reference for job retry policy, durable queues, or transcript storage.
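
One possible guard for the credentials caveat, assuming credentials arrive through the standard AWS environment variables: refuse to build a batch payload unless a session token is present, since STS temporary credentials include one and long-lived IAM user keys do not. The function name is hypothetical; take the real request shape from the AI Services docs.

```javascript
// Hypothetical helper: accepts only credentials that include a session token.
function loadTemporaryAwsCredentials(env = process.env) {
  const accessKeyId = env.AWS_ACCESS_KEY_ID;
  const secretAccessKey = env.AWS_SECRET_ACCESS_KEY;
  const sessionToken = env.AWS_SESSION_TOKEN;

  if (!accessKeyId || !secretAccessKey) {
    throw new Error('AWS credentials are not configured');
  }
  if (!sessionToken) {
    throw new Error('Refusing long-lived AWS keys: AWS_SESSION_TOKEN is missing');
  }
  return { accessKeyId, secretAccessKey, sessionToken };
}
```

This check does not confirm that the token is still valid.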

## What the blog posts add

- They reinforce the highest-value downstream use cases:
  - post-call summaries
  - ticket enrichment
  - compliance/audit logging
  - searchable archives
  - customer-support QA workflows
- They are useful for framing scenarios, but they are not authoritative documentation of the API surface.
- Keep endpoint and request-shape decisions anchored to the AI Services docs and API Hub inventory, not the blog wording.
