# Versioning and Drift

## Naming Drift in Docs

The current Zoom docs name the credentials inconsistently:
- The AI Services auth page uses `API key` / `API secret`.
- The Build-platform credentials page uses `SDK key` / `SDK secret`.
- The quickstart code uses `ZOOM_API_KEY` / `ZOOM_API_SECRET`.

Treat these differences as naming drift across the portal and the documentation, and verify the current credential labels in the Zoom developer UI before changing production code.
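
One way to contain the drift is to resolve credential names in a single place. `ZOOM_API_KEY` / `ZOOM_API_SECRET` come from the quickstart; `resolve_credentials` is a hypothetical name.

```python
import os
from typing import Mapping, Optional, Tuple

# Checked in order. The ZOOM_API_* names come from the quickstart.
CREDENTIAL_PAIRS = (
    ("ZOOM_API_KEY", "ZOOM_API_SECRET"),
)


def resolve_credentials(env: Optional[Mapping[str, str]] = None) -> Tuple[str, str]:
    """Hypothetical helper: return the first complete (key, secret) pair."""
    source = os.environ if env is None else env
    for key_name, secret_name in CREDENTIAL_PAIRS:
        key, secret = source.get(key_name), source.get(secret_name)
        # Require both halves so a key is never paired with another label's secret.
        if key and secret:
            return key, secret
    expected = " or ".join("/".join(pair) for pair in CREDENTIAL_PAIRS)
    raise RuntimeError(f"No complete credential pair found; set {expected}")
```

With this layout, a later rename touches only `CREDENTIAL_PAIRS`.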

## Product Positioning Drift

Scribe sits under `AI Services`, but related Zoom products and content may point users toward:
- RTMS for live meeting streams
- Meeting SDK Linux bots for visible in-meeting capture
- AI Companion / REST APIs for Zoom-generated summaries and transcripts
- blog or marketing material that frames Scribe inside broader speech/insights workflows

Keep the product boundaries clear:
- `scribe` = file/storage transcription service
- `rtms` = live media stream ingestion
- Meeting SDK Linux = participant bot capture / raw recording
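
These boundaries can be written down as a lookup so that a request is routed by workload type and not by marketing language. This is a minimal sketch: the product names come from this section, while the workload keys, `ROUTES`, and `route_workload` are hypothetical.

```python
# Hypothetical workload keys mapped to the products named in this section.
ROUTES = {
    "file_or_storage_transcription": "scribe",
    "live_media_stream": "rtms",
    "participant_bot_capture": "Meeting SDK Linux",
    "zoom_generated_summary_or_transcript": "AI Companion / REST APIs",
}


def route_workload(workload: str) -> str:
    """Hypothetical helper: return the product for a known workload type."""
    try:
        return ROUTES[workload]
    except KeyError:
        # Fail on unknown workloads; there is deliberately no fallback to scribe.
        raise ValueError(f"No route defined for workload: {workload}") from None
```

Raising on an unknown workload forces a manual check against the docs, which is safer than assuming Scribe covers it.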

## Workflow-Claim Drift

Some AI Services and Scribe blog posts present Scribe as part of broader voice-insights workflows, such as:
- post-call summaries
- ticket enrichment
- compliance logging
- searchable archives
- customer-support QA pipelines
- sentiment or keyword-driven downstream analytics

These are valid architectural use cases, but they do not expand the currently documented Scribe endpoint surface.

Implementation rules:
- use `scribe` for transcript generation
- use your own downstream pipeline for sentiment, classification, QA scoring, or summarization
- do not infer undocumented real-time or analytics endpoints from blog phrasing alone
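
The split between transcript generation and downstream analysis can be sketched as follows. It assumes you supply a `transcribe` callable that wraps your own Scribe integration and returns plain text. `run_pipeline`, `keyword_hits`, and the keyword list are hypothetical, and nothing here models a Scribe request or response schema.

```python
import re
from typing import Any, Callable, Dict, List, Mapping

# Hypothetical keywords for a simple keyword-driven analytics stage.
KEYWORDS = {"cancel", "refund"}


def keyword_hits(transcript: str) -> List[str]:
    """Hypothetical downstream stage: list the tracked keywords that appear."""
    words = set(re.findall(r"[a-z']+", transcript.lower()))
    return sorted(words & KEYWORDS)


def run_pipeline(
    media_ref: str,
    transcribe: Callable[[str], str],
    analyzers: Mapping[str, Callable[[str], Any]],
) -> Dict[str, Any]:
    """Hypothetical helper: transcribe once, then run each analyzer on the text."""
    # Assumption: `transcribe` wraps your Scribe integration and returns plain text.
    transcript = transcribe(media_ref)
    # Analyzers receive only the transcript text, so they stay independent of Scribe.
    analysis = {name: analyze(transcript) for name, analyze in analyzers.items()}
    return {"transcript": transcript, "analysis": analysis}
```

Because `transcribe` is injected, a change in the Scribe API affects only that wrapper, and the analyzers can be tested with a stub transcript.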

## API Surface Drift Watchpoints

Watch for changes in:
- supported storage providers beyond `S3`
- request field names in `config`
- webhook signature header conventions
- response schemas for summaries and files
- supported languages and output formats
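
One way to track these watchpoints is to keep a snapshot of the known values per area and diff it against a fresh one. This sketch assumes you collect both snapshots yourself from the docs. `diff_surface`, the area name, and `ExampleStore` are hypothetical; only `S3` comes from the list above.

```python
from typing import Dict, Iterable, List, Mapping

Snapshot = Mapping[str, Iterable[str]]


def diff_surface(baseline: Snapshot, current: Snapshot) -> Dict[str, Dict[str, List[str]]]:
    """Hypothetical helper: report added and removed values for each changed area."""
    changes = {}
    # Walk the union so areas that appear or disappear entirely are also reported.
    for area in sorted(set(baseline) | set(current)):
        before = set(baseline.get(area, ()))
        after = set(current.get(area, ()))
        if before != after:
            changes[area] = {
                "added": sorted(after - before),
                "removed": sorted(before - after),
            }
    return changes


# "ExampleStore" is a placeholder, not a real or announced provider.
baseline = {"storage_providers": ["S3"]}
current = {"storage_providers": ["S3", "ExampleStore"]}
print(diff_surface(baseline, current))
```

A renamed `config` field would show up as one removal plus one addition in the same area.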

## Review Trigger

Re-review this skill when:
- `api-hub/ai-services/methods/endpoints.json` changes
- the AI Services docs rename the Build/API credentials again
- the quickstart sample changes its webhook or upload patterns
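
The `endpoints.json` trigger can be automated by recording a fingerprint at each review. A minimal sketch, assuming a local copy of the file that parses as JSON; `fingerprint` and `needs_review` are hypothetical helpers, and where you store the reviewed digest is up to you.

```python
import hashlib
import json
from pathlib import Path


def fingerprint(text: str) -> str:
    """Hypothetical helper: SHA-256 digest of a normalized JSON document."""
    # Re-serialize so whitespace and object key order do not affect the digest.
    normalized = json.dumps(json.loads(text), sort_keys=True, separators=(",", ":"))
    return hashlib.sha256(normalized.encode("utf-8")).hexdigest()


def needs_review(path: Path, reviewed_digest: str) -> bool:
    """Hypothetical helper: True when the file differs from the reviewed version."""
    # Assumption: `path` points at a local copy of endpoints.json.
    return fingerprint(path.read_text(encoding="utf-8")) != reviewed_digest
```

Normalizing before hashing avoids re-reviews caused by formatting-only changes. This check does not cover the credential-rename or quickstart triggers.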
