# High-Level Scenarios

## Scenario 1: On-Demand Upload Transcription

Use fast mode when a user uploads one file and expects a transcript immediately.

Flow:
1. Browser uploads the file to your backend.
2. Backend generates a Build JWT.
3. Backend calls `POST /aiservices/scribe/transcribe` with that JWT.
4. Backend returns the transcript JSON to the caller.

Common downstream uses:
- post-call summaries
- ticket enrichment
- searchable clip libraries
- internal review or handoff notes

## Scenario 2: Batch S3 Archive Transcription

Use batch mode when call archives or media libraries already live in S3.

Flow:
1. Build a batch request with an S3 input prefix and output prefix.
2. Submit it with `POST /aiservices/scribe/jobs`.
3. Track job state via webhook or polling.
4. Read `/jobs/{jobId}/files` for per-file success or failure.
5. Ingest the outputs into search, analytics, or storage.

Common downstream uses:
- compliance and audit logging
- searchable webinar or podcast archives
- bulk transcript backfills
- QA scoring inputs

## Scenario 3: Zoom Recording Export + Re-Transcription

Use when you must re-transcribe Zoom-managed recordings with your own transcript settings.

Skill chain:
- `zoom-rest-api` to fetch/download recordings
- `scribe` to transcribe exported media
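
A sketch of the handoff between the two skills. The `recording_files`, `file_type`, `id`, and `download_url` fields and the `M4A`/`MP4` values are assumptions about the recording metadata; `download` and `transcribe` are hypothetical callables standing in for each skill.

```python
from typing import Callable

# Assumption: file type labels in the recording metadata, in preference order.
# Audio-only comes first because it is usually the smaller download.
PREFERRED_TYPES = ("M4A", "MP4")


def select_media(recording_files: list[dict]) -> list[dict]:
    """Return every file of the first preferred type present; other types are ignored."""
    for file_type in PREFERRED_TYPES:
        matches = [f for f in recording_files if f.get("file_type") == file_type]
        if matches:
            return matches
    return []


def retranscribe(
    recording: dict,
    download: Callable[[str], bytes],  # hypothetical: backed by zoom-rest-api
    transcribe: Callable[[bytes], dict],  # hypothetical: backed by scribe
) -> dict[str, dict]:
    """Download each selected file and map its ID to the new transcript."""
    # Assumption: these field names exist on the recording object.
    return {
        f["id"]: transcribe(download(f["download_url"]))
        for f in select_media(recording["recording_files"])
    }
```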

Typical reasons:
- you need your own retention or search pipeline
- you need transcript settings that differ from the Zoom-managed defaults
- you want to enrich recordings with your own summarization or tagging flow

## Scenario 4: Compliance / QA Processing

Use batch mode when transcripts must be generated offline for audits, QA scoring, or archival search.

Prefer:
- `word_time_offsets=true` when reviewers need precise excerpts
- `channel_separation=true` for stereo call recordings
- webhook + queue ingestion for large volumes, instead of synchronous polling
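
These preferences can be sketched as a small options builder plus a webhook handler that only enqueues work. The options go in the request's `config` object, the handler takes the job ID as an argument, the names are hypothetical, and the in-memory queue and set stand in for durable storage. Verifying the webhook sender is omitted here and should happen before enqueueing.

```python
import queue


def build_options(needs_excerpts: bool, is_stereo: bool) -> dict:
    """Hypothetical helper; these flags go in the request's `config` object."""
    return {
        "word_time_offsets": needs_excerpts,
        "channel_separation": is_stereo,
    }


class WebhookIngest:
    """Hypothetical handler for job-completion events."""

    def __init__(self) -> None:
        # In-memory stand-ins for a durable queue and a deduplication store.
        self.pending: queue.Queue = queue.Queue()
        self._seen: set[str] = set()

    def handle(self, job_id: str) -> int:
        """Enqueue the job once and return an HTTP status code."""
        if not job_id:
            return 400
        # A redelivered event is acknowledged but not queued a second time.
        if job_id not in self._seen:
            self._seen.add(job_id)
            self.pending.put(job_id)
        return 200
```

Workers drain `pending` at their own pace, so a burst of finished jobs does not slow the webhook response.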

## Scenario 5: Customer Support Voice-to-Insights Pipeline

Use when support call recordings should feed operational analytics instead of stopping at raw transcript text.

Flow:
1. Ingest call recordings from storage or exported meeting assets.
2. Transcribe with `scribe`.
3. Store the transcript with its speaker and timing metadata.
4. Run downstream sentiment, keyword, escalation, or QA logic in your own pipeline.

Guardrails:
- keep `scribe` focused on transcription
- run sentiment analysis, keyword detection, and scoring in downstream services after the transcript is generated
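
One way to keep that boundary is to normalize transcripts into your own record type and run analytics only against it. In this sketch all names are hypothetical, and plain keyword matching stands in for real escalation logic.

```python
import re
from dataclasses import dataclass

# Hypothetical watch list for illustration only.
ESCALATION_TERMS = {"refund", "cancel", "supervisor"}


@dataclass(frozen=True)
class Segment:
    """Hypothetical stored record: text plus speaker and timing metadata."""

    speaker: str
    start: float
    end: float
    text: str


def find_escalations(segments: list[Segment]) -> list[dict]:
    """Downstream step: flag segments containing a watched term as a whole word."""
    hits = []
    for segment in segments:
        words = set(re.findall(r"[a-z']+", segment.text.lower()))
        matched = sorted(words & ESCALATION_TERMS)
        if matched:
            hits.append(
                {"speaker": segment.speaker, "start": segment.start, "terms": matched}
            )
    return hits
```

Because the analytics step reads stored segments, you can change the rules and rerun them without transcribing the audio again.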

## Scenario 6: Browser Microphone Incremental Transcript

Use when a web page should capture microphone audio and show transcript updates every few seconds without switching to RTMS.

Flow:
1. Browser captures microphone audio with `MediaRecorder`.
2. Browser flushes one chunk every 5 seconds.
3. Backend accepts each chunk as a normal fast-mode upload through the async wrapper.
4. Frontend polls by request ID and appends transcript chunks in order.
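
Chunks can finish out of order, so step 4 needs a reorder buffer. This sketch shows that logic in Python for illustration (the frontend would port it); the class, its methods, and the capture-time sequence number starting at 0 are hypothetical.

```python
class OrderedTranscript:
    """Hypothetical reorder buffer for chunked fast-mode results."""

    def __init__(self) -> None:
        self._seq_by_request: dict[str, int] = {}
        self._ready: dict[int, str] = {}
        self._next_seq = 0
        self.lines: list[str] = []

    def register(self, seq: int, request_id: str) -> None:
        # Assumption: seq is assigned at capture time, not when the upload returns.
        self._seq_by_request[request_id] = seq

    def complete(self, request_id: str, text: str) -> list[str]:
        """Record a result and return the lines that became displayable.

        Pass an empty string for a failed chunk so later chunks are not blocked.
        """
        self._ready[self._seq_by_request.pop(request_id)] = text
        released = []
        # Release only the contiguous run starting at the next expected chunk.
        while self._next_seq in self._ready:
            chunk_text = self._ready.pop(self._next_seq)
            if chunk_text:
                released.append(chunk_text)
            self._next_seq += 1
        self.lines.extend(released)
        return released
```

Each upload must also be a playable file by itself. Later blobs from a single `MediaRecorder` session are not guaranteed to be, so restarting the recorder for each chunk is a common workaround.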

Guardrails:
- this is pseudo-streaming over repeated file uploads, not a live stream
- keep it to lightweight demos or constrained fallbacks
- do not make it the first choice for a live-transcription product
- if the requirement is live media stream ingestion or lower-latency continuous audio, route to `rtms`
