# Common Drift and Breaks

## 1. Auth fails even though credentials look correct

Likely causes:
- wrong credential pair from the portal
- expired JWT
- mixing Build-platform credentials with non-Build Zoom app credentials
- valid-looking key/secret pair that is not authorized for AI Services Scribe

Check:
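- the JWT `iss` claim matches the credential you intend to use
- the JWT `exp` claim is still in the future
- the current credential labels in the portal match the pair you configured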
- if the API responds with `{"code":124,"message":"Invalid Access token"}`, treat that as a real upstream auth failure, not a transport problem
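
The `iss` and `exp` checks can be scripted locally. This is a minimal diagnostic sketch, assuming the token is a standard three-part JWT and that `iss` should equal your API key. The helper names `decode_jwt_claims` and `diagnose_token` are hypothetical, and the signature is not verified.

```python
import base64
import json
import time
from typing import Optional


def decode_jwt_claims(token: str) -> dict:
    """Hypothetical helper: return the payload WITHOUT verifying the signature."""
    payload = token.split(".")[1]
    # JWT segments are base64url without padding, so restore it before decoding.
    payload += "=" * (-len(payload) % 4)
    return json.loads(base64.urlsafe_b64decode(payload))


def diagnose_token(token: str, expected_iss: str, now: Optional[float] = None) -> list:
    """Hypothetical helper: list local problems found in the iss and exp claims."""
    claims = decode_jwt_claims(token)
    now = time.time() if now is None else now
    problems = []
    # Assumption: iss is expected to carry the API key.
    if claims.get("iss") != expected_iss:
        problems.append("iss does not match the expected credential")
    exp = claims.get("exp")
    if not isinstance(exp, (int, float)):
        problems.append("exp is missing or not numeric")
    elif now >= exp:
        # exp is seconds since the epoch; the token is invalid on or after it.
        problems.append("token is expired")
    return problems
```

An empty result only rules out these two claims. If code `124` persists, suspect the secret or the Scribe authorization of the key pair.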

## 2. Fast mode request shape mismatch

The docs show a JSON body with a `file` URL, but the official quickstart also proxies multipart uploads and forwards them as a `FormData` request.

Use one clear model per service boundary:
- client upload -> your backend multipart
- backend upload proxy -> `multipart/form-data` to `/aiservices/scribe/transcribe`
- backend URL-based submit -> JSON body with `file` URL

Symptoms:
- the browser request stays pending for a long time
- the backend eventually returns a timeout or an empty upstream reply

Preferred fix:
- treat uploaded files and URL-based files as two separate request paths instead of forcing both through one JSON shape
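
A minimal sketch of the two paths, building requests without sending them. It assumes that both shapes post to `/aiservices/scribe/transcribe`, that auth is a bearer token, and that the multipart field is named `file`. The function names and `api_base` are hypothetical, and any other required request fields are omitted.

```python
import json
import urllib.request
import uuid

TRANSCRIBE_PATH = "/aiservices/scribe/transcribe"


def build_url_request(api_base: str, token: str, file_url: str) -> urllib.request.Request:
    """Hypothetical helper: URL-based submit as a JSON body with a `file` URL."""
    return urllib.request.Request(
        api_base + TRANSCRIBE_PATH,  # Assumption: same endpoint as uploads.
        data=json.dumps({"file": file_url}).encode("utf-8"),
        method="POST",
        headers={
            "Authorization": f"Bearer {token}",  # Assumption: bearer auth.
            "Content-Type": "application/json",
        },
    )


def build_upload_request(
    api_base: str, token: str, filename: str, mime_type: str, content: bytes
) -> urllib.request.Request:
    """Hypothetical helper: upload proxy as multipart/form-data.

    filename and mime_type must already be sanitized (no quotes or newlines).
    """
    boundary = uuid.uuid4().hex
    head = (
        f"--{boundary}\r\n"
        # Assumption: the multipart field is named "file".
        f'Content-Disposition: form-data; name="file"; filename="{filename}"\r\n'
        f"Content-Type: {mime_type}\r\n\r\n"
    )
    body = head.encode("utf-8") + content + f"\r\n--{boundary}--\r\n".encode("utf-8")
    return urllib.request.Request(
        api_base + TRANSCRIBE_PATH,
        data=body,
        method="POST",
        headers={
            "Authorization": f"Bearer {token}",  # Assumption: bearer auth.
            # The boundary here must match the one used in the body.
            "Content-Type": f"multipart/form-data; boundary={boundary}",
        },
    )
```

With one builder per shape, the `Content-Type` header always matches the body it describes.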

## 3. Fast mode returns `413 Request Entity Too Large`

Likely cause:
- a reverse proxy rejected the upload before the request reached your app

Known deployment check:
- if nginx fronts the app, raise `client_max_body_size` to match or exceed your server-side upload limit
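
nginx defaults `client_max_body_size` to `1m`, so most media uploads fail until it is raised. A minimal sketch, assuming the app accepts uploads up to about `100 MB`; the `110m` value and the upstream address are hypothetical.

```nginx
server {
    # Assumption: 110m leaves headroom above 100 MB for multipart overhead.
    client_max_body_size 110m;

    location / {
        # Hypothetical upstream address for your app.
        proxy_pass http://127.0.0.1:3000;
    }
}
```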

Current Scribe fast-mode API limits:
- maximum file size: `100 MB`
- maximum duration: `2 hours`
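
Checking these limits before forwarding gives users a clear error instead of a failed upload. A minimal sketch, assuming `100 MB` means 100,000,000 bytes (the stricter reading), that both limits are inclusive, and that the duration is already known; `fast_mode_violations` is a hypothetical name.

```python
# Assumption: decimal megabytes, which is stricter than 100 * 1024 * 1024.
MAX_FAST_BYTES = 100 * 1000 * 1000
MAX_FAST_SECONDS = 2 * 60 * 60


def fast_mode_violations(size_bytes: int, duration_seconds: float) -> list:
    """Hypothetical helper: list the fast-mode limits this file exceeds."""
    violations = []
    # Assumption: a file exactly at a limit is accepted.
    if size_bytes > MAX_FAST_BYTES:
        violations.append("file exceeds 100 MB")
    if duration_seconds > MAX_FAST_SECONDS:
        violations.append("duration exceeds 2 hours")
    return violations
```

A `413` for a file that passes this check points at the proxy or your own upload limit rather than at Scribe.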

## 4. Fast mode returns `504 Gateway time-out`

Likely cause:
- the request reached your backend, but synchronous processing took too long for the edge/proxy path

Observed deployment behavior:
- a request over the public HTTPS endpoint can time out even when the request is valid and the backend is healthy
- timings observed on the hosted sample:
  - ~17.2 MB MP4: ~26s
  - ~38.6 MB MP4: ~26-37s
  - ~59.2 MB MP4: ~32-34s backend completion, but some browser requests still timed out first

Guardrail:
- use fast mode for smaller, interactive files
- use batch mode for large uploads or longer media where waiting synchronously through the web UI is brittle
- add request-level logging so you can tell whether the origin completed successfully while the browser/edge timed out; log:
  - file name
  - file size
  - MIME type
  - upstream elapsed time
  - response payload size and top-level keys
- for hosted UIs, wrap fast mode in an async request/polling flow instead of holding the browser open for the entire upstream response
- if nginx access logs show `499` (client closed the connection) while app logs later show `zoom_request_finished status: 200`, the transcription succeeded and only the browser-side request path was lost

## 5. Batch job accepted but outputs never appear

Likely causes:
- S3 URI/auth mismatch
- expired STS credentials
- output layout/URI mismatch
- unreachable webhook endpoint, if you rely on callbacks

Check:
- `/jobs/{jobId}` summary
- `/jobs/{jobId}/files`
- cloud storage permissions
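
A minimal sketch that gathers both job views and the STS expiry state in one place. `get_json` is a hypothetical authenticated GET helper that takes a path relative to the Scribe API base. Responses are returned unparsed because their fields are not assumed here.

```python
from datetime import datetime, timezone
from typing import Optional
from urllib.parse import quote


def collect_batch_evidence(
    get_json, job_id: str, sts_expiration: datetime, now: Optional[datetime] = None
) -> dict:
    """Hypothetical helper: gather what is needed to triage a silent batch job."""
    # sts_expiration must be timezone-aware to compare with UTC now.
    now = now or datetime.now(timezone.utc)
    job_path = "/jobs/" + quote(job_id, safe="")
    return {
        # Assumption: get_json prefixes the API base and adds auth headers.
        "summary": get_json(job_path),
        "files": get_json(job_path + "/files"),
        # True if the credentials passed to the job have expired as of now.
        "sts_expired": now >= sts_expiration,
    }
```

Storage permissions still need a separate check against the bucket itself.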

## 6. Webhook verification fails

The current sample pattern uses:
- the `x-zm-signature` header
- the `x-zm-request-timestamp` header
- an HMAC-SHA256 signature with a `sha256=` prefix

If verification fails:
- confirm the raw body is captured before JSON parsing, since re-serialized JSON may not match the signed bytes
- confirm the timestamp header value is included in the signed string
- confirm the shared secret matches the job notification config
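
A minimal verification sketch. The signed-string layout `v0:{timestamp}:{raw body}` and the hex digest encoding are assumptions, so confirm both against the current sample before relying on them. `verify_webhook` is a hypothetical name.

```python
import hashlib
import hmac


def verify_webhook(secret: str, raw_body: bytes, timestamp: str, signature: str) -> bool:
    """Hypothetical helper.

    timestamp is the x-zm-request-timestamp value, signature is the
    x-zm-signature value, and raw_body is the request body before JSON parsing.
    """
    # ASSUMPTION: signed string layout is "v0:{timestamp}:{raw body}".
    message = b"v0:" + timestamp.encode("utf-8") + b":" + raw_body
    # ASSUMPTION: the digest is hex-encoded after the "sha256=" prefix.
    digest = hmac.new(secret.encode("utf-8"), message, hashlib.sha256).hexdigest()
    expected = "sha256=" + digest
    # Constant-time comparison avoids leaking how many characters matched.
    return hmac.compare_digest(expected.encode("utf-8"), signature.encode("utf-8"))
```

Any whitespace or key-order change in `raw_body` changes the digest. This sketch does not reject stale timestamps, so add that check if replay protection matters.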

## 7. Health check says credentials exist, but API calls still fail

Likely cause:
- the environment file contains literal placeholders such as `${ZOOM_API_KEY}` or `${ZOOM_API_SECRET}`, which pass a simple non-empty check

Guardrail:
- only treat credentials as present if they are real values, not unresolved shell placeholders
- fail fast with a clear credential error before attempting Zoom calls
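
A minimal fail-fast sketch, assuming the variables are named `ZOOM_API_KEY` and `ZOOM_API_SECRET` and that real credentials never contain `${...}`. `require_credentials` is a hypothetical name.

```python
import os
import re

# Matches an unresolved shell placeholder such as ${ZOOM_API_KEY}.
# Assumption: real credential values never contain this pattern.
PLACEHOLDER = re.compile(r"\$\{[^}]*\}")


def require_credentials(env=None) -> tuple:
    """Hypothetical helper: return (key, secret) or raise a clear error."""
    env = os.environ if env is None else env
    names = ("ZOOM_API_KEY", "ZOOM_API_SECRET")  # Assumed variable names.
    values = {name: env.get(name, "").strip() for name in names}
    bad = [n for n, v in values.items() if not v or PLACEHOLDER.search(v)]
    if bad:
        # Report variable names only; never log the values.
        raise RuntimeError("missing or unresolved credentials: " + ", ".join(bad))
    return tuple(values[name] for name in names)
```

Calling the same function from startup and from the health check keeps the two from disagreeing.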

## 8. Wrong product chosen

Symptoms:
- trying to use Scribe for live in-meeting media
- trying to use RTMS for offline archive transcription

Guardrail:
- file/storage transcription -> `scribe`
- live meeting media -> `rtms`

## 9. Browser microphone chunk 1 works but later chunks are empty

Likely cause:
- the first blob carried the container header, but later `MediaRecorder` timeslice blobs were partial WebM/Opus clusters without their own headers, so they are not standalone files

Symptoms:
- chunk 1 transcribes normally
- chunk 2 onward returns empty transcript text or much weaker results
- auth and request flow still look healthy

Preferred fix:
- do not rely on one long `MediaRecorder.start(timeslice)` session for standalone chunk uploads
- rotate the recorder per chunk instead:
  - start recorder
  - record one chunk window
  - stop recorder
  - upload that blob
  - start a new recorder for the next chunk

Guardrail:
- treat failures in browser microphone pseudo-streaming as a file-container problem first, not a Scribe language-model problem
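
A backend can test the container theory before calling Scribe, because a standalone WebM file starts with the EBML header ID `1A 45 DF A3`. A minimal sketch, assuming the chunks are WebM; the function names are hypothetical, and browsers that record other containers need a different check.

```python
# Every standalone WebM file begins with this EBML header element ID.
EBML_MAGIC = b"\x1a\x45\xdf\xa3"


def has_webm_header(chunk: bytes) -> bool:
    """Hypothetical helper: True if the chunk starts with an EBML header."""
    # Assumption: chunks are WebM. This checks the first 4 bytes only.
    return chunk.startswith(EBML_MAGIC)


def headerless_chunks(chunks: list) -> list:
    """Hypothetical helper: 1-based numbers of chunks missing the header."""
    return [i for i, chunk in enumerate(chunks, start=1) if not has_webm_header(chunk)]
```

If chunk 1 passes and every later chunk is flagged, the client is most likely still using one timesliced session. After rotating the recorder per chunk, the list should be empty.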
