---
name: setup-zoom-mcp
description: Decide when Zoom MCP is the right fit and produce a safe setup plan for Claude. Use when planning AI workflows over Zoom data, deciding between MCP and REST, or defining a hybrid MCP architecture.
argument-hint: "<AI workflow or MCP use case>"
---

# /setup-zoom-mcp

> If you see unfamiliar placeholders or need to check which tools are connected, see [CONNECTORS.md](../../CONNECTORS.md).

Plan a Zoom MCP workflow and decide when to use MCP alone versus a hybrid REST API + MCP architecture.

## Usage

```text
/setup-zoom-mcp $ARGUMENTS
```

## Workflow

1. Determine whether the goal is deterministic automation, AI tool orchestration, or a hybrid of the two.
2. If MCP is appropriate, identify the likely Zoom MCP surface and state the transport assumptions.
3. If MCP alone is not enough, define the REST API's responsibilities separately from MCP's.
4. Call out auth, scope, and client capability constraints.
5. End with a minimal proof-of-concept sequence.
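The strategy decision in steps 1 and 3 can be sketched as a per-task routing rule. This is a minimal sketch that assumes deterministic tasks, and tasks no MCP tool covers, belong to REST. That rule and every name here (`Task`, `Strategy`, `split_tasks`, `choose_strategy`, the example tasks and their flags) are hypothetical, not part of any Zoom API.

```python
from __future__ import annotations

from dataclasses import dataclass
from enum import Enum


class Strategy(Enum):
    """Hypothetical labels for the three possible recommendations."""

    REST_ONLY = "rest"
    MCP_ONLY = "mcp"
    HYBRID = "hybrid"


@dataclass(frozen=True)
class Task:
    """Hypothetical description of one unit of work in the workflow."""

    name: str
    deterministic: bool  # True if it must run the same way every time
    mcp_covers: bool  # True if a connected MCP tool can perform it


def split_tasks(tasks: list[Task]) -> tuple[list[str], list[str]]:
    """Return (MCP task names, REST task names)."""
    mcp: list[str] = []
    rest: list[str] = []
    for task in tasks:
        # Assumption: only non-deterministic tasks that MCP covers go to MCP.
        if task.mcp_covers and not task.deterministic:
            mcp.append(task.name)
        else:
            rest.append(task.name)
    return mcp, rest


def choose_strategy(tasks: list[Task]) -> Strategy:
    """Recommend hybrid when both sides own at least one task."""
    if not tasks:
        raise ValueError("describe at least one task")
    mcp, rest = split_tasks(tasks)
    if mcp and rest:
        return Strategy.HYBRID
    return Strategy.MCP_ONLY if mcp else Strategy.REST_ONLY


# Hypothetical tasks; verify mcp_covers against the connected tools.
example_tasks = [
    Task("answer questions about meetings", deterministic=False, mcp_covers=True),
    Task("nightly data export", deterministic=True, mcp_covers=False),
]
print(choose_strategy(example_tasks).value)  # prints "hybrid"
```

Routing each task individually also yields the hybrid boundary: the REST list from `split_tasks` is the set of responsibilities to define in step 3.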

## Output

- Recommended MCP strategy
- Connector expectations
- Hybrid boundaries between MCP and REST, if REST is also required
- Risks and setup notes
- Relevant skill links
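One way to keep these items consistent is to model the plan as a small record and render it as markdown. This is a minimal sketch, assuming one heading per output item; `McpPlan`, its fields, and the sample values are hypothetical rather than a required format.

```python
from __future__ import annotations

from dataclasses import dataclass, field


@dataclass
class McpPlan:
    """Hypothetical container mirroring the output items of this skill."""

    strategy: str
    connector_expectations: list[str]
    risks: list[str]
    skill_links: list[str]
    rest_required: bool = False
    hybrid_boundaries: list[str] = field(default_factory=list)

    def render(self) -> str:
        """Render the plan as markdown sections with bullet lists."""
        # A plan that needs REST must say where MCP stops and REST starts.
        if self.rest_required and not self.hybrid_boundaries:
            raise ValueError("hybrid plans must list their boundaries")
        sections = [
            ("Recommended MCP strategy", [self.strategy]),
            ("Connector expectations", self.connector_expectations),
        ]
        # The boundaries section appears only when REST is also required.
        if self.rest_required:
            sections.append(("Hybrid boundaries", self.hybrid_boundaries))
        sections.append(("Risks and setup notes", self.risks))
        sections.append(("Relevant skill links", self.skill_links))
        return "\n\n".join(
            "## " + title + "\n\n" + "\n".join("- " + item for item in items)
            for title, items in sections
        )


# Hypothetical sample values, for illustration only.
plan = McpPlan(
    strategy="Hybrid REST API + MCP",
    connector_expectations=["Zoom MCP connector is authorized"],
    risks=["Granted scopes may not cover every task"],
    skill_links=["../design-mcp-workflow/SKILL.md"],
    rest_required=True,
    hybrid_boundaries=["REST owns scheduled, deterministic jobs"],
)
print(plan.render())
```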

## Related Skills

- [design-mcp-workflow](../design-mcp-workflow/SKILL.md)
- [choose-zoom-approach](../choose-zoom-approach/SKILL.md)
