---
name: setup-zoom-oauth
description: Implement Zoom authentication correctly. Use when setting up app credentials, choosing an OAuth grant, requesting scopes, handling token refresh, or debugging auth failures.
---

# /setup-zoom-oauth

Use this skill when authentication is the blocker or when auth choices will shape the rest of the integration.

## Scope

- App type selection
- OAuth grant selection
- Scope planning
- Token exchange and refresh
- Auth debugging, including checks on environment assumptions (for example, which credentials and redirect URI each environment uses)
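
Token exchange and refresh generally share one request shape. This is a minimal sketch, assuming the token endpoint is `https://zoom.us/oauth/token`, that it accepts HTTP Basic client authentication, and that it takes a form-encoded body as in standard OAuth 2.0. Confirm these details in the oauth reference. The helper `build_token_request` and all credential values are hypothetical.

```python
import base64
from urllib.parse import urlencode
from urllib.request import Request

# Assumption: Zoom's token endpoint; confirm before use.
TOKEN_URL = "https://zoom.us/oauth/token"


def build_token_request(
    client_id: str, client_secret: str, params: dict[str, str]
) -> Request:
    """Hypothetical helper: build (but do not send) a token request."""
    # Assumption: client credentials go in an HTTP Basic header.
    credentials = base64.b64encode(f"{client_id}:{client_secret}".encode()).decode()
    return Request(
        TOKEN_URL,
        data=urlencode(params).encode(),  # form-encoded grant parameters
        headers={
            "Authorization": f"Basic {credentials}",
            "Content-Type": "application/x-www-form-urlencoded",
        },
        method="POST",
    )


# Exchange an authorization code (placeholder values).
exchange = build_token_request("id", "secret", {
    "grant_type": "authorization_code",
    "code": "CODE",
    "redirect_uri": "https://example.com/callback",
})

# Refresh uses the same endpoint and headers; only the body changes.
refresh = build_token_request("id", "secret", {
    "grant_type": "refresh_token",
    "refresh_token": "OLD",
})
```

Building the request separately from sending it makes the credentials, grant type, and redirect URI easy to inspect while debugging.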

## Workflow

1. Determine the app type and who is authorizing whom.
2. Choose the grant flow that matches that app type and actor.
3. Identify the minimum scopes the user flow requires.
4. Define token storage and refresh behavior.
5. Move to the most specific reference docs only after steps 1-4 are settled.
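
Steps 1-4 can be sketched as a small planning function that derives the grant, scopes, and storage needs from the actor and the workflow. The actor labels, action names, scope strings, `AuthPlan`, and `plan_auth` are hypothetical. The actor-to-grant mapping and the refresh-token flags are assumptions to confirm in the oauth reference.

```python
from dataclasses import dataclass

# Assumption: actor -> (grant_type, whether a refresh token is issued).
GRANTS = {
    "user_in_browser": ("authorization_code", True),
    "user_on_device": ("urn:ietf:params:oauth:grant-type:device_code", True),
    "own_account_backend": ("account_credentials", False),
}

# Hypothetical placeholders, not real Zoom scope names.
ACTION_SCOPES = {
    "list_meetings": {"example:meeting:read"},
    "create_meeting": {"example:meeting:write"},
    "view_profile": {"example:user:read"},
}


@dataclass(frozen=True)
class AuthPlan:
    grant_type: str
    scopes: tuple[str, ...]
    store_refresh_token: bool


def plan_auth(actor: str, actions: list[str]) -> AuthPlan:
    """Hypothetical helper; raises KeyError for an unknown actor or action."""
    # Steps 1-2: the actor decides the grant.
    grant_type, refreshable = GRANTS[actor]
    # Step 3: request only the scopes the listed actions need.
    scopes = set().union(*(ACTION_SCOPES[action] for action in actions))
    # Step 4: record whether a refresh token must be stored.
    return AuthPlan(grant_type, tuple(sorted(scopes)), refreshable)


plan = plan_auth("user_in_browser", ["list_meetings", "create_meeting"])
```

Deriving scopes from the action list ties every requested permission to a concrete step in the user flow.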

## Primary References

- [oauth](../oauth/SKILL.md)
- [general](../general/SKILL.md)
- [rest-api](../rest-api/SKILL.md)

## Common Mistakes

- Picking a grant before clarifying the actor (who authorizes the app) and the tenant model (one Zoom account or many)
- Asking for broad scopes before confirming the exact workflow
- Leaving refresh-token behavior and the token lifecycle (storage, expiry, refresh) undefined
- Reusing an old refresh token after a successful refresh instead of storing the newly returned one
- Debugging an auth failure as an API failure before checking app configuration (credentials, redirect URI, granted scopes)
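
The token lifecycle and stale refresh-token mistakes can be avoided by refreshing shortly before expiry and always storing the newly returned token. This is a minimal sketch, assuming standard OAuth 2.0 response fields (`access_token`, `refresh_token`, `expires_in`). `TokenManager`, the injected `refresh` and `save` callbacks, and the 60-second margin are hypothetical.

```python
import threading
import time
from dataclasses import dataclass
from typing import Callable


@dataclass(frozen=True)
class Tokens:
    access_token: str
    refresh_token: str
    expires_at: float  # Unix timestamp in seconds


class TokenManager:
    """Hypothetical helper that refreshes tokens and keeps the newest pair."""

    def __init__(
        self,
        tokens: Tokens,
        refresh: Callable[[str], dict],  # calls the token endpoint
        save: Callable[[Tokens], None],  # writes to durable storage
        margin: float = 60.0,  # assumption: refresh 60 s before expiry
    ) -> None:
        self._tokens = tokens
        self._refresh = refresh
        self._save = save
        self._margin = margin
        self._lock = threading.Lock()

    def access_token(self) -> str:
        # The lock stops two threads from sending the same refresh token.
        with self._lock:
            if time.time() < self._tokens.expires_at - self._margin:
                return self._tokens.access_token
            # Assumption: standard OAuth 2.0 response field names.
            response = self._refresh(self._tokens.refresh_token)
            # Replace the old refresh token whenever a new one is returned.
            self._tokens = Tokens(
                access_token=response["access_token"],
                refresh_token=response.get(
                    "refresh_token", self._tokens.refresh_token
                ),
                expires_at=time.time() + response["expires_in"],
            )
            # Persist so a restart does not fall back to the old token.
            self._save(self._tokens)
            return self._tokens.access_token
```

The lock covers only one process. Deployments with several instances need a shared lock or a single refresher so that each refresh token is sent once.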
