---
name: start
description: Start here for any Zoom integration or app idea. Use when you need to choose the right Zoom surface, shape the architecture, or route into the correct implementation skill without reading the whole Zoom doc set first.
---

# Start

Use this as the default entry skill for the plugin.

## What This Skill Does

- Classifies the request by job-to-be-done, not by product name alone
- Routes the request to the right implementation skill
- Pulls in product-specific Zoom references only after the route is clear
- Prevents common early mistakes, especially confusing the Meeting SDK with the Video SDK, or the REST API with MCP

## Routing Table

| If the user wants to... | Route to |
|---|---|
| Choose the right Zoom surface for a new project | [plan-zoom-product](../plan-zoom-product/SKILL.md) |
| Set up OAuth, tokens, scopes, or app credentials | [setup-zoom-oauth](../setup-zoom-oauth/SKILL.md) |
| Embed or customize a Zoom meeting flow | [build-zoom-meeting-app](../build-zoom-meeting-app/SKILL.md) |
| Build a bot, recorder, or real-time meeting processor | [build-zoom-bot](../build-zoom-bot/SKILL.md) |
| Use Zoom-hosted MCP for AI workflows | [setup-zoom-mcp](../setup-zoom-mcp/SKILL.md) |
| Debug a broken integration | [debug-zoom](../debug-zoom/SKILL.md) |
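
The table above can be sketched as a lookup from the words describing a job to a skill name. The skill names come from the table; the keyword sets and the `matching_routes` helper are hypothetical, and plain keyword matching stands in for the judgment the skill applies when it classifies a request.

```python
import re

# Skill names are from the routing table. The keyword sets are hypothetical.
ROUTES = {
    "plan-zoom-product": {"choose", "surface", "plan"},
    "setup-zoom-oauth": {"oauth", "token", "tokens", "scope", "scopes", "credentials"},
    "build-zoom-meeting-app": {"embed", "customize"},
    "build-zoom-bot": {"bot", "recorder", "processor"},
    "setup-zoom-mcp": {"mcp"},
    "debug-zoom": {"debug", "broken"},
}


def matching_routes(request: str) -> list[str]:
    """Hypothetical helper: return each skill whose keywords appear in the request."""
    # Compare whole lowercase words so that "robot" does not match "bot".
    words = set(re.findall(r"[a-z]+", request.lower()))
    return [skill for skill, keywords in ROUTES.items() if words & keywords]


print(matching_routes("Set up OAuth scopes"))    # ['setup-zoom-oauth']
print(matching_routes("My recorder is broken"))  # ['build-zoom-bot', 'debug-zoom']
```

Returning every match, rather than only the first, keeps overlapping requests visible so they can be resolved deliberately.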

## Supporting Zoom References

Use these only after selecting a route from the routing table:

- [general](../general/SKILL.md)
- [rest-api](../rest-api/SKILL.md)
- [meeting-sdk](../meeting-sdk/SKILL.md)
- [video-sdk](../video-sdk/SKILL.md)
- [webhooks](../webhooks/SKILL.md)
- [websockets](../websockets/SKILL.md)
- [oauth](../oauth/SKILL.md)
- [zoom-mcp](../zoom-mcp/SKILL.md)
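
A minimal sketch of this gating, assuming the chosen route and the needed topics are already known. The reference names and relative paths mirror the list above; the `reference_paths` helper and its parameters are hypothetical.

```python
from typing import Optional

# Reference names are from the list of supporting references.
REFERENCES = (
    "general", "rest-api", "meeting-sdk", "video-sdk",
    "webhooks", "websockets", "oauth", "zoom-mcp",
)


def reference_paths(route: Optional[str], needed: set[str]) -> list[str]:
    """Hypothetical helper: list the reference files to load for the current step."""
    if route is None:
        # No route selected yet, so load no product-specific references.
        return []
    # Keep only known references that were asked for, in list order.
    return [f"../{name}/SKILL.md" for name in REFERENCES if name in needed]


print(reference_paths(None, {"oauth"}))                # []
print(reference_paths("setup-zoom-oauth", {"oauth"}))  # ['../oauth/SKILL.md']
```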

## Operating Rules

1. Prefer one clear recommendation over a product catalog dump.
2. Ask a short clarifier only when the route is genuinely ambiguous.
3. Keep the first response architectural and actionable, then go into implementation detail in follow-ups.
4. Pull in deeper references only when they directly help the current decision or implementation.
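
Rules 1 and 2 can be sketched as a small decision function, assuming each candidate route already has a relevance score. The scores, the `margin` parameter, the `first_response` helper, and the clarifier wording are all hypothetical.

```python
def first_response(scores: dict[str, int], margin: int = 1) -> tuple[str, str]:
    """Hypothetical helper: recommend one route, or ask one short clarifier.

    `scores` (route -> relevance) and `margin` are assumptions for this sketch.
    """
    ranked = sorted(scores.items(), key=lambda item: item[1], reverse=True)
    if not ranked or ranked[0][1] == 0:
        # Nothing matched, so ask about the goal instead of listing products.
        return ("clarify", "What should the Zoom integration do?")

    best, best_score = ranked[0]
    # Routes scoring less than `margin` below the leader count as contenders.
    contenders = [route for route, score in ranked if best_score - score < margin]
    if len(contenders) == 1:
        return ("recommend", best)  # Rule 1: one clear recommendation.
    # Rule 2: ask only when the top routes cannot be separated.
    return ("clarify", "Which fits better: " + " or ".join(contenders) + "?")


print(first_response({"build-zoom-bot": 3, "setup-zoom-oauth": 1}))
# ('recommend', 'build-zoom-bot')
```

With the default margin only exact ties trigger a question; a larger margin makes the sketch ask more often.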
