# Team Chat 5-Minute Preflight Runbook

Use this before deep debugging. It catches the most common Team Chat failures fast.

## Skill Doc Standard Note

- The standard agent-skill entrypoint is `SKILL.md`.
- This runbook is a recommended operational convention, not a required skill file.
- In larger skill docs, `SKILL.md` also serves, by convention, as the navigation page.

## 1) Confirm Integration Type

- User type (Team Chat API): user OAuth + `/v2/chat/users/...`
- Bot type (Chatbot API): client credentials + `/v2/im/chat/messages`

If the auth flow and API path do not match the integration type, every later step will fail.
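
A minimal sketch of that pairing as a check, assuming user OAuth uses the standard `authorization_code` grant. `check_pairing` is a hypothetical helper, not part of any Zoom tooling.

```bash
# Hypothetical helper: compare the grant type your server uses with the API path it calls.
# Assumption: "user OAuth" means the authorization_code grant.
check_pairing() {
  grant="$1"
  api_path="$2"
  case "$grant $api_path" in
    "authorization_code /v2/chat/users/"*) echo "ok: user type (Team Chat API)" ;;
    "client_credentials /v2/im/chat/messages") echo "ok: bot type (Chatbot API)" ;;
    *) echo "mismatch: $grant with $api_path"; return 1 ;;
  esac
}

check_pairing client_credentials /v2/im/chat/messages   # prints "ok: bot type (Chatbot API)"
```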

## 2) Confirm OAuth Endpoints

- Authorize URL: `https://zoom.us/oauth/authorize`
- Token URL: `https://zoom.us/oauth/token`

If token requests hit `/oauth/token`, expect 404/HTML.
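
One way to test the token URL without your app in the path, assuming a standard OAuth 2.0 client credentials request (HTTP Basic auth plus a form-encoded `grant_type`). `probe_bot_token`, `ZOOM_CLIENT_ID`, and `ZOOM_CLIENT_SECRET` are hypothetical names.

```bash
ZOOM_TOKEN_URL="https://zoom.us/oauth/token"

# Hypothetical helper: POST a client credentials request and print only the
# HTTP status and content type, so the token itself never reaches the terminal.
# Assumption: Basic auth with client ID/secret and a form-encoded grant_type.
probe_bot_token() {
  curl -sS -o /dev/null -w '%{http_code} %{content_type}\n' \
    -u "$1:$2" \
    -d grant_type=client_credentials \
    "$ZOOM_TOKEN_URL"
}

# Usage (variable names are placeholders):
# probe_bot_token "$ZOOM_CLIENT_ID" "$ZOOM_CLIENT_SECRET"
```

If this returns JSON while your server gets HTML, the URL your server builds is the likely culprit.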

## 3) Confirm Runtime Env Loading

If credentials are split by mode, verify that your server loads each mode's file at runtime:

- `project/team-chat-api/.env`
- `project/chatbot-api/.env`

Do not assume the root `.env` is enough.
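
A quick sketch for confirming both files exist and hold non-empty values. `check_env_file` and the key names `ZOOM_CLIENT_ID` and `ZOOM_CLIENT_SECRET` are hypothetical; substitute the keys your server reads.

```bash
# Hypothetical helper: verify a .env file is readable and each key has a non-empty value.
# Assumption: plain KEY=value lines with no leading "export".
check_env_file() {
  file="$1"
  shift
  [ -r "$file" ] || { echo "missing: $file"; return 1; }
  rc=0
  for key in "$@"; do
    grep -Eq "^${key}=.+" "$file" || { echo "unset in $file: $key"; rc=1; }
  done
  return "$rc"
}

# Key names below are placeholders.
for f in project/team-chat-api/.env project/chatbot-api/.env; do
  if check_env_file "$f" ZOOM_CLIENT_ID ZOOM_CLIENT_SECRET; then echo "ok: $f"; fi
done
```

This only inspects the files on disk. The `/team-chat/api/config` probe is what shows whether the running process picked them up.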

## 4) Confirm App Routes + Reverse Proxy

- Current demo pages:
  - `/team-chat/user-demo`
  - `/team-chat/bot-demo`
- API routes should resolve under `/team-chat/api/*`

If the browser calls old routes (`/api/channel/*`) and gets a 404, either update the frontend or keep compatibility routes on the backend.
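
A rough way to separate app routing from proxy routing is to probe the same paths through both entry points. `probe_routes` is a hypothetical helper, and `/api/channel/list` is an assumed instance of the old `/api/channel/*` pattern.

```bash
# Hypothetical helper: print the HTTP status for each route under a base URL.
# Assumption: /api/channel/list stands in for the old /api/channel/* routes.
probe_routes() {
  for route in /team-chat/user-demo /team-chat/bot-demo \
               /team-chat/api/channel/list /api/channel/list; do
    code=$(curl -sS -o /dev/null -w '%{http_code}' "$1$route")
    printf '%s %s\n' "$code" "$route"
  done
}

# Usage (hosts are placeholders): run against the backend, then the proxy.
# probe_routes "http://BACKEND_HOST:BACKEND_PORT"
# probe_routes "http://YOUR_HOST:YOUR_PORT"
```

A route that answers on the backend but returns 404 through the proxy usually points at the proxy mapping. If the proxy strips the `/team-chat` prefix, adjust the backend paths to match.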

## 5) Run Curl Probes

Probe the backend directly before debugging in the browser.

```bash
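# Replace YOUR_HOST and YOUR_PORT with your deployment's values.
TEAM_CHAT_BASE_URL="http://YOUR_HOST:YOUR_PORT"

# -sS hides the progress meter but keeps errors; -i includes the status line and headers.
curl -sS "$TEAM_CHAT_BASE_URL/team-chat/api/config"
curl -sS -i "$TEAM_CHAT_BASE_URL/team-chat/api/bot/token"
curl -sS -i "$TEAM_CHAT_BASE_URL/team-chat/api/channel/list"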
```

Expected:

- `api/config` shows the required flags as configured.
- `api/bot/token` returns JSON (200 or an actionable 4xx), never an HTML 404 page.
- `api/channel/list` returns data or validation errors, not a generic 404.
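
The expectations above can be sketched as a pass/fail check. `expect_json` is a hypothetical helper; it assumes the backend sends `Content-Type: application/json` and, as a simplification, treats every 404 as a failure.

```bash
# Hypothetical helper: pass on a 2xx or 4xx JSON response, fail on anything else.
# Assumption: any 404 is a routing failure, even when the body is JSON.
expect_json() {
  result=$(curl -sS -o /dev/null -w '%{http_code} %{content_type}' "$1")
  case "$result" in
    404*) echo "FAIL $result $1"; return 1 ;;
    [24][0-9][0-9]" application/json"*) echo "PASS $result $1" ;;
    *) echo "FAIL $result $1"; return 1 ;;
  esac
}

# Usage:
# for p in config bot/token channel/list; do
#   expect_json "$TEAM_CHAT_BASE_URL/team-chat/api/$p"
# done
```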

## 6) Browser-Specific Reality Check

`ERR_BLOCKED_BY_CLIENT` usually means an extension, ad blocker, or privacy filter blocked the request before it left the browser.

- Validate with curl first.
- Re-test in Incognito.
- Temporarily disable blockers for the host.

## 7) User OAuth Callback Flow (In-App)

For user-demo, avoid the manual copy/paste flow and handle the callback in-app:

1. A UI button asks the backend to generate an authorize URL with `state`.
2. The browser redirects to the Zoom consent page.
3. The callback validates `state` and exchanges `code` for a token server-side.
4. The token is stored where the UI expects it (session, DB, or local storage for the demo).
5. The callback redirects back to user-demo.

If the callback returns but the token is missing, focus on `state` validation and the persistence path.
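
Steps 1 and 3 can be sketched as follows, assuming a standard OAuth 2.0 authorization code exchange. `start_auth`, `handle_callback`, `STATE_FILE`, `ZOOM_CLIENT_ID`, and `ZOOM_CLIENT_SECRET` are hypothetical, and a temp file stands in for the per-user session a real backend would use.

```bash
# Hypothetical stand-in for per-user session storage.
STATE_FILE="${STATE_FILE:-$(mktemp)}"

# Step 1: save a random state and print the authorize URL.
# Assumption: $1 is the redirect URI, already URL-encoded.
start_auth() {
  state=$(od -An -N16 -tx1 /dev/urandom | tr -d ' \n')
  printf '%s' "$state" > "$STATE_FILE"
  printf 'https://zoom.us/oauth/authorize?response_type=code&client_id=%s&redirect_uri=%s&state=%s\n' \
    "$ZOOM_CLIENT_ID" "$1" "$state"
}

# Step 3: args are the returned state, the returned code, and the raw redirect URI.
handle_callback() {
  expected=$(cat "$STATE_FILE")
  : > "$STATE_FILE"   # clear the saved state so it cannot be reused
  if [ -z "$expected" ] || [ "$1" != "$expected" ]; then
    echo "state mismatch" >&2
    return 1
  fi
  # Assumption: Basic auth plus standard form-encoded token parameters.
  curl -sS -u "$ZOOM_CLIENT_ID:$ZOOM_CLIENT_SECRET" \
    --data-urlencode "grant_type=authorization_code" \
    --data-urlencode "code=$2" \
    --data-urlencode "redirect_uri=$3" \
    "https://zoom.us/oauth/token"
}
```

In this sketch a lost or overwritten `state` stops the flow before any token request, which is one way a callback can return with no token stored.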

## 8) Fast Decision Tree

- **404 on bot token** -> check the token URL (`https://zoom.us/oauth/token`), then the proxy path.
- **All channel APIs 404** -> route mismatch (old UI vs new backend routes).
- **OAuth works but sends fail** -> wrong scopes or app type mismatch.
- **Works with curl but fails in the browser** -> request blocked by the client, or old JS cached.
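
For the route-mismatch and cached-JS branches, it may help to check what the server currently sends. `find_legacy_routes` is a hypothetical helper; it assumes old routes appear as quoted string literals starting with `/api/channel/`.

```bash
# Hypothetical helper: print lines of a served page or script that use old routes.
# Assumption: requiring a leading quote skips new /team-chat/api/channel/ paths.
find_legacy_routes() {
  curl -sS -H 'Cache-Control: no-cache' "$1" | grep -nE "[\"'\`]/api/channel/"
}

# Usage: repeat for each JS asset the page loads.
# find_legacy_routes "$TEAM_CHAT_BASE_URL/team-chat/user-demo"
```

Matches suggest the server still ships the old UI. No matches in the page or its scripts suggests the stale copy lives in the browser cache.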
