---
name: build-zoom-team-chat-app
description: "Reference skill for Zoom Team Chat. Use after routing to a chat workflow when building user-scoped messaging integrations, chatbot experiences, rich cards, buttons, slash commands, or chat webhooks."
triggers:
  - "zoom team chat"
  - "zoom chatbot"
  - "zoom messaging"
  - "team chat api"
  - "chatbot api"
  - "zoom slash commands"
  - "zoom chat integration"
---

# /build-zoom-team-chat-app

Background reference for Zoom Team Chat integrations. Use this after the workflow is clear, especially when the Team Chat API versus Chatbot API distinction matters.

## Read This First (Critical)

There are two different integration types and they are not interchangeable:

1. **Team Chat API (user type)**
   - Sends messages as a real authenticated user
   - Uses **User OAuth** (`authorization_code`)
   - Endpoint family: `/v2/chat/users/...`

2. **Chatbot API (bot type)**
   - Sends messages as your bot identity
   - Uses **Client Credentials** (`client_credentials`)
   - Endpoint family: `/v2/im/chat/messages`

Pick the type before writing code: each one has its own auth flow, scopes, and endpoints, so a token obtained for one type will not work against the other type's endpoints.

**Official Documentation**: https://developers.zoom.us/docs/team-chat/  
**Chatbot Documentation**: https://developers.zoom.us/docs/team-chat/chatbot/extend/  
**API Reference**: https://developers.zoom.us/docs/api/rest/reference/chatbot/

## Quick Links

**New to Team Chat? Follow this path:**

1. **[Get Started](get-started.md)** - End-to-end fast path (user type vs bot type)
2. **[Choose Your API](concepts/api-selection.md)** - Team Chat API vs Chatbot API
3. **[Environment Setup](concepts/environment-setup.md)** - Credentials, scopes, app configuration
4. **[OAuth Setup](examples/oauth-setup.md)** - Complete authentication flow
5. **[Send First Message](examples/send-message.md)** - Working code to send messages

**Reference:**
- **[Chatbot Message Cards](references/message-cards.md)** - Complete card component reference
- **[Webhook Events](references/webhook-events.md)** - All webhook event types
- **[API Reference](references/api-reference.md)** - Endpoints, methods, parameters
- **[Sample Applications](references/samples.md)** - 10+ official sample apps
- **Integrated Index** - see the section below in this file

**Having issues?**
- Authentication errors → [OAuth Troubleshooting](troubleshooting/oauth-issues.md)
- Webhook not receiving events → [Webhook Setup Guide](troubleshooting/webhook-issues.md)
- Messages not sending → [Common Issues](troubleshooting/common-issues.md)
- Start with quick checks → [5-Minute Runbook](RUNBOOK.md)

**OAuth endpoint sanity check:**
- Authorize URL: `https://zoom.us/oauth/authorize`
- Token URL: `https://zoom.us/oauth/token`
- If a token request returns a 404 or an HTML page, check that you are posting to the full URL `https://zoom.us/oauth/token` and not to `/oauth/token` on another host.

**Building Interactive Bots?**
- [Button Actions](examples/button-actions.md) - Handle button clicks
- [Form Submissions](examples/form-submissions.md) - Process form data
- [Slash Commands](examples/slash-commands.md) - Create custom commands

## Quick Decision: Which API?

| Use Case | API to Use |
|----------|------------|
| Send notifications from scripts/CI/CD | **Team Chat API** |
| Automate messages as a user | **Team Chat API** |
| Build an interactive chatbot | **Chatbot API** |
| Respond to slash commands | **Chatbot API** |
| Create messages with buttons/forms | **Chatbot API** |
| Handle user interactions | **Chatbot API** |

### Team Chat API (User-Level)
- Messages appear as sent by the **authenticated user**
- Requires **User OAuth** (`authorization_code` flow)
- Endpoint: `POST https://api.zoom.us/v2/chat/users/me/messages`
- Scopes: `chat_message:write`, `chat_channel:read`

### Chatbot API (Bot-Level)
- Messages appear as sent by your **bot**
- Requires **Client Credentials** grant
- Endpoint: `POST https://api.zoom.us/v2/im/chat/messages`
- Scopes: `imchat:bot` (auto-added)
- **Rich cards**: buttons, forms, dropdowns, images
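
The decision table and the two profiles above can be captured in one lookup so the grant type, endpoint, and scopes always travel together. This is a minimal sketch: the values come from this section, while `API_PROFILES`, `chooseApi`, and its flags are hypothetical names, not part of any Zoom SDK.

```javascript
// Hypothetical lookup: keeps grant type, endpoint, and scopes paired per API type
const API_PROFILES = {
  user: {
    name: 'Team Chat API',
    grantType: 'authorization_code',
    sendUrl: 'https://api.zoom.us/v2/chat/users/me/messages',
    scopes: ['chat_message:write', 'chat_channel:read']
  },
  bot: {
    name: 'Chatbot API',
    grantType: 'client_credentials',
    sendUrl: 'https://api.zoom.us/v2/im/chat/messages',
    scopes: ['imchat:bot']
  }
};

// Hypothetical helper: any interactive requirement points to the Chatbot API
function chooseApi({ buttonsOrForms = false, slashCommands = false } = {}) {
  return buttonsOrForms || slashCommands ? API_PROFILES.bot : API_PROFILES.user;
}

console.log(chooseApi({ slashCommands: true }).name); // Chatbot API
```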

## Prerequisites

### System Requirements

- Zoom account
- Account owner or admin access, or a role with **Zoom for developers** enabled
  - To enable: **User Management** → **Roles** → **Role Settings** → **Advanced features** → Enable **Zoom for developers**

### Create Zoom App

1. Go to [Zoom App Marketplace](https://marketplace.zoom.us/)
2. Click **Develop** → **Build App**
3. Select **General App** (OAuth)

> ⚠️ **Do NOT use Server-to-Server OAuth** - S2S apps don't have the Chatbot/Team Chat feature. Only General App (OAuth) supports chatbots.

### Required Credentials

From Zoom Marketplace → Your App:

| Credential | Location | Used By |
|------------|----------|---------|
| Client ID | App Credentials → Development | Both APIs |
| Client Secret | App Credentials → Development | Both APIs |
| Account ID | App Credentials → Development | Chatbot API |
| Bot JID | Features → Chatbot → Bot Credentials | Chatbot API |
| Secret Token | Features → Team Chat Subscriptions | Chatbot API |

**See**: [Environment Setup Guide](concepts/environment-setup.md) for complete configuration steps.
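
A startup check can report missing credentials before the first API call fails. In this sketch, `ZOOM_BOT_JID` and `ZOOM_VERIFICATION_TOKEN` (assumed here to hold the Secret Token) are the names used elsewhere in this file; the other variable names and `missingCredentials` are assumptions, so match them to your own `.env` keys.

```javascript
// Assumed env names, except ZOOM_BOT_JID and ZOOM_VERIFICATION_TOKEN
const SHARED = ['ZOOM_CLIENT_ID', 'ZOOM_CLIENT_SECRET'];
const REQUIRED = {
  user: SHARED,
  bot: [...SHARED, 'ZOOM_ACCOUNT_ID', 'ZOOM_BOT_JID', 'ZOOM_VERIFICATION_TOKEN']
};

// Hypothetical helper: returns the names of unset or empty variables
function missingCredentials(apiType, env = process.env) {
  const keys = REQUIRED[apiType];
  if (!keys) throw new Error(`Unknown API type: ${apiType}`);
  return keys.filter((key) => !env[key]);
}

const missing = missingCredentials('bot');
if (missing.length > 0) {
  console.warn(`Missing credentials: ${missing.join(', ')}`);
}
```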

## Quick Start: Team Chat API

Send a message as a user:

```javascript
// 1. Get access token via OAuth
const accessToken = await getOAuthToken(); // See examples/oauth-setup.md

// 2. Send message to channel
const response = await fetch('https://api.zoom.us/v2/chat/users/me/messages', {
  method: 'POST',
  headers: {
    'Authorization': `Bearer ${accessToken}`,
    'Content-Type': 'application/json'
  },
  body: JSON.stringify({
    message: 'Hello from CI/CD pipeline!',
    to_channel: 'CHANNEL_ID'
  })
});

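// fetch() does not reject on HTTP errors, so check the status explicitly
if (!response.ok) {
  throw new Error(`Send failed: ${response.status} ${await response.text()}`);
}

const data = await response.json();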
// { "id": "msg_abc123", "date_time": "2024-01-15T10:30:00Z" }
```

**Complete example**: [Send Message Guide](examples/send-message.md)
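
Step 1 hides the `authorization_code` flow behind `getOAuthToken()`. The two requests involved might look like the sketch below, assuming the standard OAuth 2.0 parameter names (`response_type`, `client_id`, `redirect_uri`, `state`, `code`) and Basic client authentication. Both helper functions are hypothetical.

```javascript
const AUTHORIZE_URL = 'https://zoom.us/oauth/authorize';
const TOKEN_URL = 'https://zoom.us/oauth/token';

// Hypothetical helper: URL the user visits to grant access
function buildAuthorizeUrl({ clientId, redirectUri, state }) {
  const url = new URL(AUTHORIZE_URL);
  url.search = new URLSearchParams({
    response_type: 'code', // assumed standard OAuth 2.0 parameter names
    client_id: clientId,
    redirect_uri: redirectUri,
    state
  }).toString();
  return url.toString();
}

// Hypothetical helper: fetch() arguments that trade the returned code for tokens
function buildTokenRequest({ clientId, clientSecret, code, redirectUri }) {
  const basic = Buffer.from(`${clientId}:${clientSecret}`).toString('base64');
  return {
    url: TOKEN_URL,
    init: {
      method: 'POST',
      headers: {
        'Authorization': `Basic ${basic}`,
        'Content-Type': 'application/x-www-form-urlencoded'
      },
      body: new URLSearchParams({
        grant_type: 'authorization_code',
        code,
        redirect_uri: redirectUri
      }).toString()
    }
  };
}
```

Generate a random `state` per login and compare it on the redirect, then call `fetch(url, init)` with the result of `buildTokenRequest`.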

## Quick Start: Chatbot API

Build an interactive chatbot:

```javascript
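// Env variable names are assumptions; match them to your own .env keys
const CLIENT_ID = process.env.ZOOM_CLIENT_ID;
const CLIENT_SECRET = process.env.ZOOM_CLIENT_SECRET;

// 1. Get chatbot token (client_credentials)
async function getChatbotToken() {
  const credentials = Buffer.from(
    `${CLIENT_ID}:${CLIENT_SECRET}`
  ).toString('base64');

  const response = await fetch('https://zoom.us/oauth/token', {
    method: 'POST',
    headers: {
      'Authorization': `Basic ${credentials}`,
      'Content-Type': 'application/x-www-form-urlencoded'
    },
    body: 'grant_type=client_credentials'
  });

  if (!response.ok) {
    throw new Error(`Token request failed: ${response.status}`);
  }
  return (await response.json()).access_token;
}

const accessToken = await getChatbotToken();

// 2. Send chatbot message with buttons
// `payload` is the payload object of the incoming webhook event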
const response = await fetch('https://api.zoom.us/v2/im/chat/messages', {
  method: 'POST',
  headers: {
    'Authorization': `Bearer ${accessToken}`,
    'Content-Type': 'application/json'
  },
  body: JSON.stringify({
    robot_jid: process.env.ZOOM_BOT_JID,
    to_jid: payload.toJid,           // From webhook
    account_id: payload.accountId,   // From webhook
    content: {
      head: {
        text: 'Build Notification',
        sub_head: { text: 'CI/CD Pipeline' }
      },
      body: [
        { type: 'message', text: 'Deployment successful!' },
        {
          type: 'fields',
          items: [
            { key: 'Branch', value: 'main' },
            { key: 'Commit', value: 'abc123' }
          ]
        },
        {
          type: 'actions',
          items: [
            { text: 'View Logs', value: 'view_logs', style: 'Primary' },
            { text: 'Dismiss', value: 'dismiss', style: 'Default' }
          ]
        }
      ]
    }
  })
});
```

**Complete example**: [Chatbot Setup Guide](examples/chatbot-setup.md)

## Key Features

### Team Chat API

| Feature | Description |
|---------|-------------|
| **Send Messages** | Post messages to channels or direct messages |
| **List Channels** | Get user's channels with metadata |
| **Create Channels** | Create public/private channels programmatically |
| **Threaded Replies** | Reply to specific messages in threads |
| **Edit/Delete** | Modify or remove messages |

### Chatbot API

| Feature | Description |
|---------|-------------|
| **Rich Message Cards** | Headers, images, fields, buttons, forms |
| **Slash Commands** | Custom `/commands` trigger webhooks |
| **Button Actions** | Interactive buttons with webhook callbacks |
| **Form Submissions** | Collect user input with forms |
| **Dropdown Selects** | Channel, member, date/time pickers |
| **LLM Integration** | Forward user input to an LLM (Claude, GPT, etc.) and reply with its output |

## Webhook Events (Chatbot API)

| Event | Trigger | Use Case |
|-------|---------|----------|
| `bot_notification` | User messages bot or uses slash command | Process commands, integrate LLM |
| `bot_installed` | Bot added to account | Initialize bot state |
| `interactive_message_actions` | Button clicked | Handle button actions |
| `chat_message.submit` | Form submitted | Process form data |
| `app_deauthorized` | Bot removed | Cleanup |

**See**: [Webhook Events Reference](references/webhook-events.md)
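
One way to route these events is a map from event name to handler. This minimal sketch assumes the webhook body has the shape `{ event, payload }`; the handlers are placeholders that only return a description of the work they would do.

```javascript
// Placeholder handlers: replace the return values with real logic
const handlers = new Map([
  ['bot_notification', (payload) => `run command: ${payload.cmd}`],
  ['bot_installed', (payload) => `initialize account ${payload.accountId}`],
  ['interactive_message_actions', (payload) => `button: ${payload.actionItem.value}`],
  ['chat_message.submit', () => 'process form'],
  ['app_deauthorized', () => 'clean up stored data']
]);

// Assumed body shape: { event, payload }
function dispatch({ event, payload }) {
  const handler = handlers.get(event);
  // Ignore unknown events instead of throwing
  return handler ? handler(payload) : null;
}

console.log(dispatch({ event: 'bot_notification', payload: { cmd: 'status' } }));
// run command: status
```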

## Message Card Components

Build rich interactive messages with these components:

| Component | Description |
|-----------|-------------|
| **header** | Title and subtitle (sent as `content.head` and its `sub_head`) |
| **message** | Plain text |
| **fields** | Key-value pairs |
| **actions** | Buttons (Primary, Danger, Default styles) |
| **section** | Colored sidebar grouping |
| **attachments** | Images with links |
| **divider** | Horizontal line |
| **form_field** | Text input |
| **dropdown** | Select menu |
| **date_picker** | Date selection |

**See**: [Message Cards Reference](references/message-cards.md) for the complete component catalog.
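
A small builder keeps card JSON consistent across messages. This sketch covers only the header, `message`, `fields`, and `actions` components, using the shapes from the Chatbot API quick start; `buildCard` and its parameters are hypothetical.

```javascript
// Hypothetical helper: returns an object for the `content` field
function buildCard({ title, subtitle, text, fields = {}, buttons = [] }) {
  const head = { text: title };
  if (subtitle) head.sub_head = { text: subtitle };

  const body = [{ type: 'message', text }];

  // Turn { Branch: 'main' } into [{ key: 'Branch', value: 'main' }]
  const items = Object.entries(fields).map(([key, value]) => ({ key, value: String(value) }));
  if (items.length > 0) body.push({ type: 'fields', items });

  if (buttons.length > 0) {
    body.push({
      type: 'actions',
      items: buttons.map(({ text: label, value, style = 'Default' }) => ({ text: label, value, style }))
    });
  }
  return { head, body };
}

const card = buildCard({
  title: 'Build Notification',
  text: 'Deployment failed',
  fields: { Branch: 'main' },
  buttons: [{ text: 'Roll Back', value: 'rollback', style: 'Danger' }]
});
```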

## Architecture Patterns

### Chatbot Lifecycle

```
User types /command → Webhook receives bot_notification
                            ↓
                     payload.cmd = "user's input"
                            ↓
                     Process command
                            ↓
                     Send response via sendChatbotMessage()
```
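
The "Process command" step usually starts by splitting `payload.cmd` into a subcommand and arguments. This sketch assumes `cmd` holds the text typed after the slash command; `parseCommand` and the `help` fallback are illustrative choices.

```javascript
// Hypothetical helper; assumes cmd is the text after the slash command
function parseCommand(cmd = '') {
  // filter(Boolean) drops the empty string produced by blank input
  const [subcommand = 'help', ...args] = cmd.trim().split(/\s+/).filter(Boolean);
  return { subcommand: subcommand.toLowerCase(), args };
}

const parsed = parseCommand('Deploy main now');
// { subcommand: 'deploy', args: ['main', 'now'] }
```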

### LLM Integration Pattern

```javascript
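// callClaude() and sendChatbotMessage() are helpers your app defines
// Assumes the webhook body has the shape { event, payload }
async function handleEvent({ event, payload }) {
  switch (event) {
    case 'bot_notification': {
      const { toJid, cmd, accountId } = payload;

      // 1. Call your LLM
      const llmResponse = await callClaude(cmd);

      // 2. Send response back
      await sendChatbotMessage(toJid, accountId, {
        body: [{ type: 'message', text: llmResponse }]
      });
      break;
    }
  }
}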
```

**See**: [LLM Integration Guide](examples/llm-integration.md)
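
The snippets in this file call `sendChatbotMessage(toJid, accountId, content)` without defining it. One possible definition, assuming the request shape from the Chatbot API quick start and Node.js 18+ for the global `fetch`, is sketched here. `createSender` and its options are hypothetical.

```javascript
const SEND_URL = 'https://api.zoom.us/v2/im/chat/messages';

// Hypothetical factory: binds the token source and bot JID once
function createSender({ getToken, botJid, fetchImpl = fetch }) {
  return async function sendChatbotMessage(toJid, accountId, content) {
    const response = await fetchImpl(SEND_URL, {
      method: 'POST',
      headers: {
        'Authorization': `Bearer ${await getToken()}`,
        'Content-Type': 'application/json'
      },
      body: JSON.stringify({
        robot_jid: botJid,
        to_jid: toJid,
        account_id: accountId,
        content
      })
    });
    if (!response.ok) {
      throw new Error(`Chatbot send failed: ${response.status}`);
    }
    return response.json();
  };
}
```

Pass `getChatbotToken` as `getToken` and `process.env.ZOOM_BOT_JID` as `botJid`. Injecting `fetchImpl` lets you test handlers without calling Zoom.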

## Sample Applications

| Sample | Description | Link |
|--------|-------------|------|
| **Chatbot Quickstart** | Official tutorial (recommended start) | [GitHub](https://github.com/zoom/chatbot-nodejs-quickstart) |
| **Claude Chatbot** | AI chatbot with Anthropic Claude | [GitHub](https://github.com/zoom/zoom-chatbot-claude-sample) |
| **Unsplash Chatbot** | Image search with database | [GitHub](https://github.com/zoom/unsplash-chatbot) |
| **ERP Chatbot** | Oracle ERP with scheduled alerts | [GitHub](https://github.com/zoom/zoom-erp-chatbot-sample) |
| **Task Manager** | Full CRUD app | [GitHub](https://github.com/zoom/task-manager-sample) |

**See**: [Sample Applications Guide](references/samples.md) for analysis of all 10 samples

## Common Operations

### Send Message to Channel

```javascript
// Team Chat API
await fetch('https://api.zoom.us/v2/chat/users/me/messages', {
  method: 'POST',
  headers: { 'Authorization': `Bearer ${token}` },
  body: JSON.stringify({
    message: 'Hello!',
    to_channel: 'CHANNEL_ID'
  })
});
```

### Handle Button Click

```javascript
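// Webhook handler; assumes the body has the shape { event, payload }
// sendChatbotMessage() is a helper your app defines
async function handleEvent({ event, payload }) {
  switch (event) {
    case 'interactive_message_actions': {
      const { actionItem, toJid, accountId } = payload;

      // actionItem.value matches the `value` set on the clicked button
      if (actionItem.value === 'approve') {
        await sendChatbotMessage(toJid, accountId, {
          body: [{ type: 'message', text: '✅ Approved!' }]
        });
      }
      break;
    }
  }
}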
```

### Verify Webhook Signature

```javascript
function verifyWebhook(req) {
  const message = `v0:${req.headers['x-zm-request-timestamp']}:${JSON.stringify(req.body)}`;
  const hash = crypto.createHmac('sha256', process.env.ZOOM_VERIFICATION_TOKEN)
    .update(message)
    .digest('hex');
  return req.headers['x-zm-signature'] === `v0=${hash}`;
}
```
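
To exercise `verifyWebhook` locally, you can sign a fake request with the same `v0:{timestamp}:{body}` scheme. This is a test-only sketch: `signTestRequest` and the secret value are hypothetical, and a timestamp in seconds is an assumption (the signature treats it as an opaque string).

```javascript
const crypto = require('node:crypto');

// Hypothetical test helper: builds a request-like object with valid headers
function signTestRequest(body, secret, timestamp = String(Math.floor(Date.now() / 1000))) {
  const message = `v0:${timestamp}:${JSON.stringify(body)}`;
  const hash = crypto.createHmac('sha256', secret).update(message).digest('hex');
  return {
    body,
    headers: {
      'x-zm-request-timestamp': timestamp,
      'x-zm-signature': `v0=${hash}`
    }
  };
}

const fakeRequest = signTestRequest(
  { event: 'bot_notification', payload: { cmd: 'status' } },
  'test-secret' // placeholder; use the same value your verifier reads
);
```

Changing any byte of `body` after signing should make verification fail, which is a useful negative test.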

## Deployment

### ngrok for Local Development

```bash
# Install ngrok
npm install -g ngrok

# Expose local server
ngrok http 4000

# Use HTTPS URL as Bot Endpoint URL in Zoom Marketplace
# Example: https://abc123.ngrok.io/webhook
```
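
ngrok needs a local server on port 4000 that accepts `POST /webhook`. A minimal sketch using only Node's built-in `http` module follows; `createHandler` and `startServer` are hypothetical names, and signature verification is left out for brevity, so add it before exposing the endpoint.

```javascript
const http = require('node:http');

// Hypothetical handler factory; no signature check here (add one in real use)
function createHandler(onEvent) {
  return (req, res) => {
    if (req.method !== 'POST' || req.url !== '/webhook') {
      res.writeHead(404);
      res.end();
      return;
    }
    const chunks = [];
    req.on('data', (chunk) => chunks.push(chunk));
    req.on('end', () => {
      let body;
      try {
        body = JSON.parse(Buffer.concat(chunks).toString('utf8'));
      } catch {
        res.writeHead(400);
        res.end();
        return;
      }
      // Acknowledge first so slow work (such as an LLM call) does not delay the reply
      res.writeHead(200);
      res.end();
      // Log rejections from async handlers instead of crashing the process
      Promise.resolve(onEvent(body)).catch(console.error);
    });
  };
}

function startServer(onEvent, port = 4000) {
  return http.createServer(createHandler(onEvent)).listen(port);
}
```

Call `startServer((body) => console.log(body.event))`, then run `ngrok http 4000`.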

### Production Deployment

**See**: [Deployment Guide](concepts/deployment.md) for:
- Nginx reverse proxy setup
- Base path configuration
- OAuth redirect URI setup

## Limitations

| Limit | Value |
|-------|-------|
| Message length | 4,096 characters |
| File size | 512 MB |
| Members per channel | 10,000 |
| Channels per user | 500 |
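
Long output such as logs or LLM replies can exceed the 4,096-character message limit. One option is to split it across several messages. In this sketch, `splitMessage` is a hypothetical helper.

```javascript
const MAX_MESSAGE_LENGTH = 4096;

// Hypothetical helper
function splitMessage(text, limit = MAX_MESSAGE_LENGTH) {
  // Array.from iterates by code point, so surrogate pairs stay intact
  const chars = Array.from(text);
  const parts = [];
  for (let i = 0; i < chars.length; i += limit) {
    parts.push(chars.slice(i, i + limit).join(''));
  }
  return parts;
}

const sizes = splitMessage('a'.repeat(9000)).map((part) => part.length);
// [4096, 4096, 808]
```

Send the parts sequentially (await each call) so they arrive in order.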

## Security Best Practices

1. **Verify webhook signatures** - Always validate the `x-zm-signature` header before processing an event
2. **Sanitize messages** - Limit to 4,096 characters and remove control characters
3. **Validate JIDs** - Check that the format is `user@domain` or `channel@domain`
4. **Environment variables** - Never hardcode credentials
5. **Use HTTPS** - Required for production webhooks

**See**: [Security Best Practices](concepts/security.md)
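
Message sanitizing and JID validation (items 2 and 3) can be sketched as two small checks. Both helpers are hypothetical; keeping tabs and line breaks is a design choice, and the JID test checks only the `name@domain` shape, not whether the JID exists.

```javascript
const MAX_LENGTH = 4096;

// Hypothetical helper: strips ASCII control characters except tab, LF, and CR
function sanitizeMessage(text) {
  const cleaned = String(text).replace(/[\u0000-\u0008\u000B\u000C\u000E-\u001F\u007F]/g, '');
  // Truncate by code point so an emoji is never cut in half
  return Array.from(cleaned).slice(0, MAX_LENGTH).join('');
}

// Hypothetical helper: shape check only (one "@", no whitespace, both sides non-empty)
function looksLikeJid(value) {
  return typeof value === 'string' && /^[^@\s]+@[^@\s]+$/.test(value);
}
```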

## Complete Documentation Library

### Core Concepts (Start Here!)
- **[API Selection Guide](concepts/api-selection.md)** - Choose Team Chat API vs Chatbot API
- **[Environment Setup](concepts/environment-setup.md)** - Complete credentials guide
- **[Authentication Flows](concepts/authentication.md)** - OAuth vs Client Credentials
- **[Webhook Architecture](concepts/webhooks.md)** - How webhooks work
- **[Message Card Structure](concepts/message-structure.md)** - Card component hierarchy

### Complete Examples
- **[OAuth Setup](examples/oauth-setup.md)** - Full OAuth implementation
- **[Send Message](examples/send-message.md)** - Team Chat API message sending
- **[Chatbot Setup](examples/chatbot-setup.md)** - Complete chatbot with webhooks
- **[Button Actions](examples/button-actions.md)** - Handle interactive buttons
- **[Form Submissions](examples/form-submissions.md)** - Process form data
- **[Slash Commands](examples/slash-commands.md)** - Create custom commands
- **[LLM Integration](examples/llm-integration.md)** - Claude/GPT integration
- **[Scheduled Alerts](examples/scheduled-alerts.md)** - Cron + incoming webhooks
- **[Channel Management](examples/channel-management.md)** - Create/manage channels

### References
- **[API Reference](references/api-reference.md)** - All endpoints and methods
- **[Webhook Events](references/webhook-events.md)** - Complete event reference
- **[Message Cards](references/message-cards.md)** - All card components
- **[Sample Applications](references/samples.md)** - Analysis of 10 official samples
- **[Error Codes](references/error-codes.md)** - Error handling guide

### Troubleshooting
- **[OAuth Issues](troubleshooting/oauth-issues.md)** - Authentication failures
- **[Webhook Issues](troubleshooting/webhook-issues.md)** - Webhook debugging
- **[Common Issues](troubleshooting/common-issues.md)** - Quick diagnostics

## Resources

- **Official Docs**: https://developers.zoom.us/docs/team-chat/
- **API Reference**: https://developers.zoom.us/docs/api/rest/reference/chatbot/
- **Dev Forum**: https://devforum.zoom.us/
- **App Marketplace**: https://marketplace.zoom.us/

---

**Need help?** Start with the Integrated Index section below for complete navigation.

---

## Integrated Index

_This section was migrated from `SKILL.md`._

Complete navigation guide for the Zoom Team Chat skill.

## Quick Start Paths

- Start here: [Get Started](get-started.md)
- Fast troubleshooting first: [5-Minute Runbook](RUNBOOK.md)

### Path 1: Team Chat API (User-Level Messaging)

For sending messages as a user account.

1. [API Selection Guide](concepts/api-selection.md) - Confirm Team Chat API is right
2. [Environment Setup](concepts/environment-setup.md) - Get credentials
3. [OAuth Setup Example](examples/oauth-setup.md) - Implement authentication
4. [Send Message Example](examples/send-message.md) - Send your first message

### Path 2: Chatbot API (Interactive Bots)

For building interactive chatbots with rich messages.

1. [API Selection Guide](concepts/api-selection.md) - Confirm Chatbot API is right
2. [Environment Setup](concepts/environment-setup.md) - Get credentials (including Bot JID)
3. [Webhook Architecture](concepts/webhooks.md) - Understand webhook events
4. [Chatbot Setup Example](examples/chatbot-setup.md) - Build your first bot
5. [Message Cards Reference](references/message-cards.md) - Create rich messages

## Core Concepts

Essential understanding for both APIs.

| Document | Description |
|----------|-------------|
| [API Selection Guide](concepts/api-selection.md) | Choose Team Chat API vs Chatbot API |
| [Environment Setup](concepts/environment-setup.md) | Complete credentials and app configuration |
| [Authentication Flows](concepts/authentication.md) | OAuth vs Client Credentials |
| [Webhook Architecture](concepts/webhooks.md) | How webhooks work (Chatbot API) |
| [Message Card Structure](concepts/message-structure.md) | Card component hierarchy |
| [Deployment Guide](concepts/deployment.md) | Production deployment strategies |
| [Security Best Practices](concepts/security.md) | Secure your integration |

## Complete Examples

Working code for common scenarios.

### Authentication
| Example | Description |
|---------|-------------|
| [OAuth Setup](examples/oauth-setup.md) | User OAuth flow implementation |
| [Token Management](examples/token-management.md) | Refresh tokens, expiration handling |

### Basic Operations
| Example | Description |
|---------|-------------|
| [Send Message](examples/send-message.md) | Team Chat API message sending |
| [Chatbot Setup](examples/chatbot-setup.md) | Complete chatbot with webhooks |
| [List Channels](examples/channel-management.md) | Get user's channels |
| [Create Channel](examples/channel-management.md) | Create public/private channels |

### Interactive Features (Chatbot API)
| Example | Description |
|---------|-------------|
| [Button Actions](examples/button-actions.md) | Handle button clicks |
| [Form Submissions](examples/form-submissions.md) | Process form data |
| [Slash Commands](examples/slash-commands.md) | Create custom commands |
| [Dropdown Selects](examples/dropdown-selects.md) | Channel/member pickers |

### Advanced Integration
| Example | Description |
|---------|-------------|
| [LLM Integration](examples/llm-integration.md) | Integrate Claude/GPT |
| [Scheduled Alerts](examples/scheduled-alerts.md) | Cron + incoming webhooks |
| [Database Integration](examples/database-integration.md) | Store conversation state |
| [Multi-Step Workflows](examples/multi-step-workflows.md) | Complex user interactions |

## References

### API Documentation
| Reference | Description |
|-----------|-------------|
| [API Reference](references/api-reference.md) | Pointers and common endpoints |
| [Webhook Events](references/webhook-events.md) | Event types and handling checklist |
| [Message Cards](references/message-cards.md) | All card components |
| [Error Codes](references/error-codes.md) | Error handling guide |

### Sample Applications
| Reference | Description |
|-----------|-------------|
| [Sample Applications](references/samples.md) | Sample app index/notes |

### Field Guides
| Reference | Description |
|-----------|-------------|
| [JID Formats](references/jid-formats.md) | Understanding JID identifiers |
| [Scopes Reference](references/scopes.md) | Common scopes |
| [Rate Limits](references/rate-limits.md) | Throttling guidance |

## Troubleshooting

| Guide | Description |
|-------|-------------|
| [Common Issues](troubleshooting/common-issues.md) | Quick diagnostics and solutions |
| [OAuth Issues](troubleshooting/oauth-issues.md) | Authentication failures |
| [Webhook Issues](troubleshooting/webhook-issues.md) | Webhook debugging |
| [Message Issues](troubleshooting/message-issues.md) | Message sending problems |
| [Deployment Issues](troubleshooting/deployment-issues.md) | Production problems |

## Architecture Patterns

### Chatbot Lifecycle

```
User Action → Webhook → Process → Response
```

### LLM Integration Pattern

```
User Input → Chatbot receives → Call LLM → Send response
```

### Approval Workflow Pattern

```
Request → Send card with buttons → User clicks → Update status → Notify
```
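
The approval flow needs a way to tie a click back to its request. This sketch assumes you encode the request ID in the button `value` (for example `approve:req-1`) and keeps state in an in-memory `Map`; the function names and that encoding are illustrative, and a real bot would likely persist state in a database.

```javascript
// In-memory store for illustration only; lost on restart
const requests = new Map();
const NEXT_STATUS = new Map([['approve', 'approved'], ['reject', 'rejected']]);

// Hypothetical helper: records the request and returns card content with buttons
function createRequest(id, summary) {
  requests.set(id, { summary, status: 'pending' });
  return {
    head: { text: 'Approval needed' },
    body: [
      { type: 'message', text: summary },
      {
        type: 'actions',
        items: [
          { text: 'Approve', value: `approve:${id}`, style: 'Primary' },
          { text: 'Reject', value: `reject:${id}`, style: 'Danger' }
        ]
      }
    ]
  };
}

// Hypothetical helper: updates status and returns the notification content
function handleClick(actionItem) {
  const [action, id] = actionItem.value.split(':'); // assumes IDs contain no ":"
  const request = requests.get(id);
  const status = NEXT_STATUS.get(action);
  // Guard against unknown actions and repeat clicks on a decided request
  if (!request || !status || request.status !== 'pending') {
    return { body: [{ type: 'message', text: 'No pending request for this action.' }] };
  }
  request.status = status;
  return { body: [{ type: 'message', text: `${request.summary}: ${status}` }] };
}
```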

## Common Use Cases

### Notifications
- CI/CD build notifications
- Server monitoring alerts
- Scheduled reports
- System health checks

### Workflows
- Approval requests
- Task assignment
- Status updates
- Form submissions

### Integrations
- LLM-powered assistants
- Database queries
- External API integration
- File/image sharing

### Automation
- Scheduled messages
- Auto-responses
- Data collection
- Report generation

## Resource Links

### Official Documentation
- **[Team Chat Docs](https://developers.zoom.us/docs/team-chat/)** - Official overview
- **[Chatbot Docs](https://developers.zoom.us/docs/team-chat/chatbot/extend/)** - Chatbot guide
- **[API Reference](https://developers.zoom.us/docs/api/rest/reference/chatbot/)** - REST API docs
- **[App Marketplace](https://marketplace.zoom.us/)** - Create and manage apps

### Sample Code
- **[Chatbot Quickstart](https://github.com/zoom/chatbot-nodejs-quickstart)** - Official tutorial
- **[Claude Chatbot](https://github.com/zoom/zoom-chatbot-claude-sample)** - AI integration
- **[Unsplash Chatbot](https://github.com/zoom/unsplash-chatbot)** - Image search bot
- **[ERP Chatbot](https://github.com/zoom/zoom-erp-chatbot-sample)** - Enterprise integration
- **[Task Manager](https://github.com/zoom/task-manager-sample)** - Full CRUD app

### Tools
- **[App Card Builder](https://appssdk.zoom.us/cardbuilder/)** - Visual card designer
- **[ngrok](https://ngrok.com/)** - Local webhook testing
- **[Postman](https://www.postman.com/)** - API testing

### Community
- **[Developer Forum](https://devforum.zoom.us/)** - Ask questions
- **[GitHub Discussions](https://github.com/zoom)** - Community support
- **[Developer Support](https://devsupport.zoom.us)** - Official support

## Documentation Status

### ✅ Complete
- Main `SKILL.md` entry point
- API Selection Guide
- Environment Setup
- Webhook Architecture
- Chatbot Setup Example (complete working code)
- Message Cards Reference
- Common Issues Troubleshooting

### 📝 Pending (High Priority)
- OAuth Setup Example
- Send Message Example
- Button Actions Example
- LLM Integration Example
- Webhook Events Reference
- API Reference
- Sample Applications Analysis

### 📋 Planned (Lower Priority)
- Form Submissions Example
- Channel Management Examples
- Database Integration Example
- Error Codes Reference
- Rate Limits Guide
- Deployment troubleshooting

## Getting Started Checklist

### For Team Chat API

- [ ] Read [API Selection Guide](concepts/api-selection.md)
- [ ] Complete [Environment Setup](concepts/environment-setup.md)
- [ ] Obtain Client ID, Client Secret
- [ ] Add required scopes
- [ ] Implement OAuth flow
- [ ] Send first message

### For Chatbot API

- [ ] Read [API Selection Guide](concepts/api-selection.md)
- [ ] Complete [Environment Setup](concepts/environment-setup.md)
- [ ] Obtain Client ID, Client Secret, Bot JID, Secret Token, Account ID
- [ ] Enable Team Chat in Features
- [ ] Configure Bot Endpoint URL and Slash Command
- [ ] Set up ngrok for local testing
- [ ] Implement webhook handler
- [ ] Send first chatbot message

## Version History

- **v1.0** (2026-02-09) - Initial comprehensive documentation
  - Core concepts (API selection, environment setup, webhooks)
  - Complete chatbot setup example
  - Message cards reference
  - Common issues troubleshooting

## Support

Use this SKILL.md as the navigation hub for Team Chat API selection, setup, examples, and troubleshooting.

## Environment Variables

- See [references/environment-variables.md](references/environment-variables.md) for standardized `.env` keys and where to find each value.
