# API Selection Guide

Zoom Team Chat offers **two distinct APIs** for different use cases. Choose the right one before you start building.

## Critical First Decision

Pick one of these integration types before writing code:

- **User type** -> Team Chat API -> User OAuth -> `/v2/chat/users/...`
- **Bot type** -> Chatbot API -> Client Credentials -> `/v2/im/chat/messages`

Most implementation issues come from pairing user-type auth with bot-type endpoints, or bot-type auth with user-type endpoints.
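
One way to catch that mismatch early is to check the token's grant type against the endpoint before each call. This is a minimal sketch that covers only the two integration types listed above. `INTEGRATIONS` and `assertTokenMatchesEndpoint` are hypothetical names, and it assumes your app records which grant type produced each token.

```javascript
// Hypothetical lookup: each integration type pairs one grant type with one endpoint prefix.
const INTEGRATIONS = {
  user: { grantType: 'authorization_code', pathPrefix: '/v2/chat/users/' },
  bot: { grantType: 'client_credentials', pathPrefix: '/v2/im/chat/messages' }
};

// Hypothetical helper: throws when the token's grant type does not fit the endpoint.
// Assumes the caller tracks the grant type alongside the token.
function assertTokenMatchesEndpoint(grantType, url) {
  const { pathname } = new URL(url);
  const match = Object.values(INTEGRATIONS).find((i) => pathname.startsWith(i.pathPrefix));
  if (!match) {
    throw new Error(`Unknown chat endpoint: ${pathname}`);
  }
  if (match.grantType !== grantType) {
    throw new Error(`${pathname} needs a ${match.grantType} token, got ${grantType}`);
  }
}

// A bot token on the bot endpoint passes without throwing.
assertTokenMatchesEndpoint('client_credentials', 'https://api.zoom.us/v2/im/chat/messages');
```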

## Quick Decision Matrix

| Use Case | API to Use | Messages Appear As |
|----------|------------|-------------------|
| Send notifications from scripts/CI/CD | **Team Chat API** | Authenticated user |
| Automate messages as a user | **Team Chat API** | Authenticated user |
| Build an interactive chatbot | **Chatbot API** | Your bot |
| Respond to slash commands | **Chatbot API** | Your bot |
| Create messages with buttons/forms | **Chatbot API** | Your bot |
| Handle user interactions | **Chatbot API** | Your bot |

## Team Chat API (User-Level Messaging)

### What It Is

The Team Chat API allows your application to send messages **as an authenticated user**. Messages appear in Team Chat as if the user sent them manually.

### When to Use

✅ **Use Team Chat API when:**
- You want to send simple text messages programmatically
- Messages should appear as sent by a specific user
- You're building CI/CD notifications
- You're automating user-level messaging
- You don't need interactive components (buttons, forms)

### Key Characteristics

| Aspect | Details |
|--------|---------|
| **Authentication** | User OAuth (authorization_code flow) |
| **Endpoint** | `POST https://api.zoom.us/v2/chat/users/me/messages` |
| **Message Format** | Plain text or markdown |
| **Scopes** | `chat_message:write`, `chat_channel:read` |
| **User Experience** | Messages appear from the authenticated user |
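
The characteristics above can be sketched as a single request. This assumes Node.js 18+ (built-in `fetch`) and a user access token you already hold. `sendUserMessage` is a hypothetical helper, and the `message` and `to_channel` body fields are assumptions to verify against the official API reference.

```javascript
// Hypothetical helper: posts a plain text message to a channel as the authenticated user.
async function sendUserMessage(userAccessToken, channelId, text) {
  const response = await fetch('https://api.zoom.us/v2/chat/users/me/messages', {
    method: 'POST',
    headers: {
      'Authorization': `Bearer ${userAccessToken}`,
      'Content-Type': 'application/json'
    },
    // Assumed body fields: confirm `message` and `to_channel` in the API reference.
    body: JSON.stringify({ message: text, to_channel: channelId })
  });

  // fetch does not reject on HTTP errors, so check the status explicitly.
  if (!response.ok) {
    throw new Error(`Team Chat API returned ${response.status}: ${await response.text()}`);
  }
  return response.json();
}
```

A CI job could call `await sendUserMessage(token, channelId, 'Build #123 completed successfully')`, and the message would appear under the token owner's name.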

### Example Use Cases

1. **CI/CD Notifications**
   ```
   User: "Build #123 completed successfully"
   ```

2. **Automated Reporting**
   ```
   User: "Daily sales report: $10,000"
   ```

3. **Task Reminders**
   ```
   User: "Reminder: Team meeting in 15 minutes"
   ```

## Chatbot API (Bot-Level Interactions)

### What It Is

The Chatbot API allows your application to send messages **as a bot**. Bots can send rich, interactive messages with buttons, forms, and images, and they can handle user interactions via webhooks.

### When to Use

✅ **Use Chatbot API when:**
- You want to build an interactive chatbot
- You need rich message formatting (cards, buttons, forms)
- You want to handle slash commands (e.g., `/weather`)
- You need to respond to button clicks or form submissions
- You're integrating LLMs (Claude, GPT, etc.)
- You want scheduled notifications that appear from a bot rather than a user

### Key Characteristics

| Aspect | Details |
|--------|---------|
| **Authentication** | Client Credentials grant |
| **Endpoint** | `POST https://api.zoom.us/v2/im/chat/messages` |
| **Message Format** | Rich cards with components |
| **Scopes** | `imchat:bot` (added automatically) |
| **User Experience** | Messages appear from your bot |
| **Interactivity** | Buttons, forms, dropdowns, webhooks |
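
To make "rich cards with components" concrete, here is a rough sketch of a card payload with a title, a text block, and buttons. `buildCardMessage` and the sample JIDs are hypothetical. The field names (`robot_jid`, `to_jid`, `account_id`, `content.head`, `content.body`) and the component shapes are assumptions to check against the Chatbot API reference.

```javascript
// Hypothetical helper: builds the JSON body for POST /v2/im/chat/messages.
// All field names below are assumptions; verify them in the Chatbot API reference.
function buildCardMessage({ robotJid, toJid, accountId, title, text, buttons }) {
  return {
    robot_jid: robotJid,   // the Bot JID from your app's credentials
    to_jid: toJid,         // the user or channel receiving the message
    account_id: accountId,
    content: {
      head: { text: title },
      body: [
        { type: 'message', text },
        {
          type: 'actions',
          // `value` identifies the button when its click is delivered to your webhook.
          items: buttons.map(({ label, value }) => ({ text: label, value, style: 'Default' }))
        }
      ]
    }
  };
}

// Placeholder identifiers for illustration only.
const supportCard = buildCardMessage({
  robotJid: 'bot-jid',
  toJid: 'user-jid',
  accountId: 'account-id',
  title: 'Support Bot',
  text: 'How can I help you?',
  buttons: [
    { label: 'Help Center', value: 'help' },
    { label: 'Report Bug', value: 'bug' }
  ]
});
```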

### Example Use Cases

1. **Support Bot**
   ```
   Bot: "How can I help you?"
   [Help Center] [Contact Support] [Report Bug]
   ```

2. **Approval Workflow**
   ```
   Bot: "Expense Report: $500"
   Branch: main
   Requester: John
   [Approve] [Reject]
   ```

3. **AI Assistant**
   ```
   User: "/ask What's the weather?"
   Bot: "The weather in San Francisco is 72°F and sunny."
   ```
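
All three examples depend on routing incoming webhook events to a handler. A minimal sketch of that routing follows. `routeBotEvent` is a hypothetical helper, and the event names (`bot_notification`, `interactive_message_actions`) and payload fields (`cmd`, `actionItem.value`) are assumptions to confirm against the webhook documentation. The HTTP server and request verification are left out.

```javascript
// Hypothetical router: turns a parsed webhook body into reply text, or null to ignore it.
// Event names and payload fields are assumptions; confirm them in the webhook docs.
function routeBotEvent({ event, payload }) {
  switch (event) {
    case 'bot_notification':
      // Slash command: `cmd` is assumed to hold the text the user typed.
      return `You asked: ${payload.cmd}`;
    case 'interactive_message_actions': {
      // Button click: `actionItem.value` is assumed to hold the clicked button's value.
      const action = payload.actionItem.value;
      if (action === 'approve') return 'Expense approved';
      if (action === 'reject') return 'Expense rejected';
      return `Unhandled action: ${action}`;
    }
    default:
      return null;
  }
}
```

Keeping the router free of network calls makes it easy to unit test; the caller sends the returned text through the Chatbot API.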

## Feature Comparison

| Feature | Team Chat API | Chatbot API |
|---------|---------------|-------------|
| **Plain Text Messages** | ✅ | ✅ |
| **Markdown** | ✅ | ✅ |
| **Rich Cards** | ❌ | ✅ |
| **Buttons** | ❌ | ✅ |
| **Forms** | ❌ | ✅ |
| **Dropdowns** | ❌ | ✅ |
| **Images** | ✅ (basic) | ✅ (rich) |
| **Slash Commands** | ❌ | ✅ |
| **Webhooks** | ❌ | ✅ |
| **Button Click Handling** | ❌ | ✅ |
| **Form Submissions** | ❌ | ✅ |

## Authentication Comparison

### Team Chat API (User OAuth)

**Flow**: authorization_code  
**Requires**: User login and consent  
**Token Scope**: User's data only

```javascript
// Step 1: Redirect user to OAuth consent page
const authUrl = `https://zoom.us/oauth/authorize?response_type=code&client_id=${CLIENT_ID}&redirect_uri=${REDIRECT_URI}`;

// Step 2: Exchange auth code for access token
const tokens = await exchangeCodeForToken(code);

// Step 3: Use access token to send messages
fetch('https://api.zoom.us/v2/chat/users/me/messages', {
  headers: { 'Authorization': `Bearer ${tokens.access_token}` }
});
```
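
Step 2 relies on `exchangeCodeForToken`, which your app has to supply. One possible version, assuming the standard OAuth 2.0 authorization code exchange and Node.js 18+, is sketched here. The environment variable names are hypothetical.

```javascript
// Sketch of the app-defined helper used in Step 2.
// ZOOM_CLIENT_ID, ZOOM_CLIENT_SECRET, and ZOOM_REDIRECT_URI are hypothetical env var names.
async function exchangeCodeForToken(code) {
  const { ZOOM_CLIENT_ID, ZOOM_CLIENT_SECRET, ZOOM_REDIRECT_URI } = process.env;
  const credentials = Buffer.from(`${ZOOM_CLIENT_ID}:${ZOOM_CLIENT_SECRET}`).toString('base64');

  const response = await fetch('https://zoom.us/oauth/token', {
    method: 'POST',
    headers: {
      'Authorization': `Basic ${credentials}`,
      'Content-Type': 'application/x-www-form-urlencoded'
    },
    // redirect_uri must match the value sent in the authorize step.
    body: new URLSearchParams({
      grant_type: 'authorization_code',
      code,
      redirect_uri: ZOOM_REDIRECT_URI
    }).toString()
  });

  if (!response.ok) {
    throw new Error(`Token exchange failed with ${response.status}: ${await response.text()}`);
  }
  return response.json(); // expected to include access_token
}
```

Run this on the server so the client secret never reaches the browser.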

### Chatbot API (Client Credentials)

**Flow**: client_credentials  
**Requires**: No user login  
**Token Scope**: Bot actions only

```javascript
// Step 1: Get bot token (no user interaction)
const credentials = Buffer.from(`${CLIENT_ID}:${CLIENT_SECRET}`).toString('base64');
const response = await fetch('https://zoom.us/oauth/token', {
  method: 'POST',
  headers: { 'Authorization': `Basic ${credentials}` },
  body: 'grant_type=client_credentials'
});

const { access_token } = await response.json();

// Step 2: Use access token to send bot messages
fetch('https://api.zoom.us/v2/im/chat/messages', {
  headers: { 'Authorization': `Bearer ${access_token}` }
});
```
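
Because this flow needs no user, the app can request a new bot token whenever the old one expires instead of once per message. A minimal caching sketch, assuming the token response includes the standard OAuth 2.0 `expires_in` field (in seconds); `createBotTokenProvider` and the 60-second safety margin are illustrative choices.

```javascript
// Hypothetical factory: returns an async function that reuses a bot token until near expiry.
function createBotTokenProvider(clientId, clientSecret, now = Date.now) {
  let cached = null;

  return async function getBotToken() {
    if (cached && now() < cached.refreshAt) {
      return cached.token;
    }

    const credentials = Buffer.from(`${clientId}:${clientSecret}`).toString('base64');
    const response = await fetch('https://zoom.us/oauth/token', {
      method: 'POST',
      headers: {
        'Authorization': `Basic ${credentials}`,
        'Content-Type': 'application/x-www-form-urlencoded'
      },
      body: 'grant_type=client_credentials'
    });
    if (!response.ok) {
      throw new Error(`Bot token request failed with ${response.status}`);
    }

    // Assumes expires_in is in seconds; refresh 60 seconds early as a safety margin.
    const { access_token, expires_in } = await response.json();
    cached = { token: access_token, refreshAt: now() + (expires_in - 60) * 1000 };
    return cached.token;
  };
}
```

Create the provider once at startup, then call `await getBotToken()` before each bot message.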

## Can I Use Both?

**Yes!** You can use both APIs in the same application.

**Example**: Task management app
- **Team Chat API**: User creates a task → message appears as "User created task #123"
- **Chatbot API**: Bot sends reminders → "Task #123 is due today [View] [Snooze]"
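
The task management example might look like the sketch below, where each function takes the token that matches its API. The function names are hypothetical, and the request body fields are assumptions to verify against the two API references.

```javascript
// Hypothetical shared helper: POSTs JSON with a bearer token and fails on non-2xx responses.
async function postJson(url, token, body) {
  const response = await fetch(url, {
    method: 'POST',
    headers: { 'Authorization': `Bearer ${token}`, 'Content-Type': 'application/json' },
    body: JSON.stringify(body)
  });
  if (!response.ok) {
    throw new Error(`${url} returned ${response.status}`);
  }
  return response.json();
}

// Team Chat API: user token, plain text. Body fields are assumptions.
function announceTaskCreated(userToken, channelId, taskId) {
  return postJson('https://api.zoom.us/v2/chat/users/me/messages', userToken, {
    message: `User created task #${taskId}`,
    to_channel: channelId
  });
}

// Chatbot API: bot token, card with buttons. Body fields are assumptions.
function sendTaskReminder(botToken, { robotJid, toJid, accountId }, taskId) {
  return postJson('https://api.zoom.us/v2/im/chat/messages', botToken, {
    robot_jid: robotJid,
    to_jid: toJid,
    account_id: accountId,
    content: {
      head: { text: `Task #${taskId} is due today` },
      body: [{
        type: 'actions',
        items: [
          { text: 'View', value: `view:${taskId}`, style: 'Primary' },
          { text: 'Snooze', value: `snooze:${taskId}`, style: 'Default' }
        ]
      }]
    }
  });
}
```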

## Decision Tree

```
Need rich interactive messages?
├─ Yes → Chatbot API
└─ No
   └─ Need webhooks (slash commands, button clicks)?
      ├─ Yes → Chatbot API
      └─ No
         └─ Messages should appear as user?
            ├─ Yes → Team Chat API
            └─ No → Chatbot API
```
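
The tree above can be sketched as a small function, which shows that only one path leads to the Team Chat API. `chooseApi` and its option names are hypothetical.

```javascript
// Hypothetical helper: walks the decision tree from top to bottom.
function chooseApi({ richMessages = false, webhooks = false, appearAsUser = false } = {}) {
  if (richMessages) return 'Chatbot API';  // cards, buttons, forms
  if (webhooks) return 'Chatbot API';      // slash commands, button clicks
  return appearAsUser ? 'Team Chat API' : 'Chatbot API';
}

chooseApi({ appearAsUser: true });                 // 'Team Chat API'
chooseApi({ webhooks: true, appearAsUser: true }); // 'Chatbot API'
```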

## Common Misconceptions

### ❌ "I need to use Server-to-Server OAuth for bots"
**Reality**: Chatbots require a **General App (OAuth)**, not a Server-to-Server (S2S) OAuth app. S2S apps don't support the Chatbot feature.

### ❌ "Team Chat API can send buttons"
**Reality**: Only the Chatbot API supports interactive components (buttons, forms, dropdowns).

### ❌ "Chatbot API requires user login"
**Reality**: The Chatbot API uses the client_credentials flow, so no user login is needed to get a bot token.

### ❌ "The OAuth token endpoint is `/oauth/token` under the API base URL"
**Reality**: The token endpoint is not under `https://api.zoom.us/v2`. Use the full URL `https://zoom.us/oauth/token` for token exchange, and `https://zoom.us/oauth/authorize` for the user consent step.

### ❌ "I can only use one API per app"
**Reality**: You can use both APIs in the same application.

## Next Steps

### If you chose **Team Chat API**:
1. [Environment Setup](environment-setup.md) - Get credentials
2. [OAuth Setup](../examples/oauth-setup.md) - Implement OAuth flow
3. [Send Message](../examples/send-message.md) - Send your first message

### If you chose **Chatbot API**:
1. [Environment Setup](environment-setup.md) - Get credentials (including Bot JID)
2. [Chatbot Setup](../examples/chatbot-setup.md) - Build your first bot
3. [Webhook Architecture](webhooks.md) - Understand webhook events

## Resources

- [Official Team Chat API Docs](https://developers.zoom.us/docs/api/rest/reference/chat/)
- [Official Chatbot API Docs](https://developers.zoom.us/docs/api/rest/reference/chatbot/)
- [Chatbot Quickstart Sample](https://github.com/zoom/chatbot-nodejs-quickstart)
