# Authentication Flows (Team Chat vs Chatbot)

Zoom Team Chat integrations commonly use one of two auth models:

## Team Chat API (user-level)

Use **User OAuth (authorization code grant)** when messages and actions should appear to come from a user.

- Typical endpoint:
  - Send message (as the user): `POST /v2/chat/users/me/messages`
- Typical scopes:
  - `chat_message:write`
  - `chat_channel:read` (for listing channels)
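
A minimal sketch of a user-level send, assuming you already hold a user access token with the scopes above. The `https://api.zoom.us` host and the `message` / `to_channel` body fields are assumptions to check against the Zoom API reference, and `build_user_message_request` is a hypothetical helper.

```python
import json
import urllib.request

API_BASE = "https://api.zoom.us"  # Assumption: API host


def build_user_message_request(
    access_token: str, channel_id: str, text: str
) -> urllib.request.Request:
    """Hypothetical helper: build (but do not send) a post-as-user request."""
    # Assumption: body field names "message" and "to_channel".
    body = {"message": text, "to_channel": channel_id}
    return urllib.request.Request(
        f"{API_BASE}/v2/chat/users/me/messages",
        data=json.dumps(body).encode("utf-8"),
        headers={
            # The user's token determines who "me" refers to.
            "Authorization": f"Bearer {access_token}",
            "Content-Type": "application/json",
        },
        method="POST",
    )


# Placeholder values; pass the request to urllib.request.urlopen() to send it.
request = build_user_message_request("USER_ACCESS_TOKEN", "CHANNEL_ID", "Hello")
```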

## Chatbot API (bot-level)

Use the **client credentials grant** when messages and actions should appear to come from a bot.

- Typical endpoint:
  - Send bot message: `POST /v2/im/chat/messages`
- Typical scope:
  - `imchat:bot` (added by enabling the Chatbot feature on the app)
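
The bot flow takes two calls: fetch an app token, then post with it. A minimal sketch, assuming standard OAuth 2.0 client authentication (HTTP Basic header, form-encoded `grant_type`). The `https://api.zoom.us` host and the `robot_jid`, `to_jid`, `account_id`, and `content` fields are assumptions to verify (your app type may require more fields), and both helper names are hypothetical.

```python
import base64
import json
import urllib.parse
import urllib.request

TOKEN_URL = "https://zoom.us/oauth/token"
API_BASE = "https://api.zoom.us"  # Assumption: API host


def build_bot_token_request(client_id: str, client_secret: str) -> urllib.request.Request:
    """Hypothetical helper: build a client credentials token request."""
    # Assumption: the app authenticates with HTTP Basic (client_id:client_secret).
    basic = base64.b64encode(f"{client_id}:{client_secret}".encode()).decode()
    return urllib.request.Request(
        TOKEN_URL,
        data=urllib.parse.urlencode({"grant_type": "client_credentials"}).encode(),
        headers={
            "Authorization": f"Basic {basic}",
            "Content-Type": "application/x-www-form-urlencoded",
        },
        method="POST",
    )


def build_bot_message_request(
    bot_token: str, robot_jid: str, to_jid: str, account_id: str, text: str
) -> urllib.request.Request:
    """Hypothetical helper: build a post-as-bot request."""
    # Assumption: field names and content layout below.
    body = {
        "robot_jid": robot_jid,
        "to_jid": to_jid,
        "account_id": account_id,
        "content": {
            "head": {"text": "Bot update"},
            "body": [{"type": "message", "text": text}],
        },
    }
    return urllib.request.Request(
        f"{API_BASE}/v2/im/chat/messages",
        data=json.dumps(body).encode("utf-8"),
        headers={
            "Authorization": f"Bearer {bot_token}",
            "Content-Type": "application/json",
        },
        method="POST",
    )


# Placeholder values; nothing is sent until you call urllib.request.urlopen().
token_request = build_bot_token_request("CLIENT_ID", "CLIENT_SECRET")
message_request = build_bot_message_request(
    "BOT_TOKEN", "ROBOT_JID", "TO_JID", "ACCOUNT_ID", "Hello"
)
```

There is no browser redirect in this flow, so run it server-side and keep the client secret out of front-end code.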

## Decision Checklist

- If you need to post to a channel “as a bot” and handle slash command interactions, use the **Chatbot API**.
- If you need to post “as the user” (and respect the user’s channel membership), use the **Team Chat API**.
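
If one app supports both modes, the checklist can be kept in a single lookup so the grant type, endpoint, and scopes never get mixed. A minimal sketch: the endpoints and scopes come from this page, the grant type strings are the standard OAuth 2.0 names, and `AuthFlow`, `FLOWS`, and `choose_flow` are hypothetical names.

```python
from dataclasses import dataclass


@dataclass(frozen=True)
class AuthFlow:
    """Hypothetical record of the settings that must travel together."""

    grant_type: str
    send_path: str
    scopes: tuple


# Hypothetical lookup keyed by the identity the message should appear under.
FLOWS = {
    "user": AuthFlow(
        "authorization_code",
        "/v2/chat/users/me/messages",
        ("chat_message:write", "chat_channel:read"),
    ),
    "bot": AuthFlow("client_credentials", "/v2/im/chat/messages", ("imchat:bot",)),
}


def choose_flow(post_as: str) -> AuthFlow:
    """Return the flow for "user" or "bot"; reject anything else."""
    if post_as not in FLOWS:
        raise ValueError(f"post_as must be one of {sorted(FLOWS)}")
    return FLOWS[post_as]
```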

## Common Pitfalls

- **Server-to-Server OAuth** is not a fit for Zoom Team Chat chatbot features.
- Team Chat API calls require a user token with the right scopes; “invalid access token” errors are almost always missing scopes or wrong app type.
- OAuth URL split is easy to mix up:
  - authorize step: `https://zoom.us/oauth/authorize`
  - token step (all grant types): `https://zoom.us/oauth/token`
- In browser demos, complete OAuth end-to-end in app (state verify -> callback -> code exchange -> token store) to avoid copy/paste mistakes.
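
A minimal sketch of the end-to-end user flow, showing which URL each step uses and why `state` is checked before the code is exchanged. It assumes standard OAuth 2.0 parameter names and HTTP Basic client authentication; `session` (a server-side, per-user dict), the `send` hook, and all function names are hypothetical.

```python
import base64
import json
import secrets
import urllib.parse
import urllib.request

AUTHORIZE_URL = "https://zoom.us/oauth/authorize"
TOKEN_URL = "https://zoom.us/oauth/token"


def send_json(request: urllib.request.Request) -> dict:
    """Hypothetical helper: send the request and decode the JSON response."""
    with urllib.request.urlopen(request, timeout=10) as response:
        return json.load(response)


def start_authorization(session: dict, client_id: str, redirect_uri: str) -> str:
    """Hypothetical helper: store a fresh state value and return the redirect URL."""
    session["oauth_state"] = secrets.token_urlsafe(32)
    # Assumption: standard OAuth 2.0 query parameter names.
    query = urllib.parse.urlencode({
        "response_type": "code",
        "client_id": client_id,
        "redirect_uri": redirect_uri,
        "state": session["oauth_state"],
    })
    return f"{AUTHORIZE_URL}?{query}"


def handle_callback(
    session: dict,
    callback_url: str,
    client_id: str,
    client_secret: str,
    redirect_uri: str,
    send=send_json,
) -> dict:
    """Hypothetical helper: verify state, exchange the code, store the tokens."""
    params = urllib.parse.parse_qs(urllib.parse.urlparse(callback_url).query)

    # Pop the stored state so it can be used only once.
    expected = session.pop("oauth_state", "")
    received = params.get("state", [""])[0]
    if not expected or not secrets.compare_digest(expected.encode(), received.encode()):
        raise ValueError("state mismatch")
    if "code" not in params:
        raise ValueError("callback has no authorization code")

    # Assumption: HTTP Basic client authentication with a form-encoded body.
    basic = base64.b64encode(f"{client_id}:{client_secret}".encode()).decode()
    request = urllib.request.Request(
        TOKEN_URL,
        data=urllib.parse.urlencode({
            "grant_type": "authorization_code",
            "code": params["code"][0],
            "redirect_uri": redirect_uri,
        }).encode(),
        headers={
            "Authorization": f"Basic {basic}",
            "Content-Type": "application/x-www-form-urlencoded",
        },
        method="POST",
    )
    session["tokens"] = send(request)
    return session["tokens"]
```

Rejecting a mismatched `state` first means a forged callback never reaches the token endpoint. Run `handle_callback` on the server, since it needs the client secret.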
