# Deployment Guide (Team Chat / Chatbot)

## Basic Requirements

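- Your webhook endpoint must be publicly reachable over HTTPS so Zoom can deliver events to it.
- Keep credentials out of the repo; supply them at runtime (e.g. environment variables or a secret manager):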
  - `ZOOM_CLIENT_ID`
  - `ZOOM_CLIENT_SECRET`
  - `ZOOM_BOT_JID` (chatbot only)
  - `ZOOM_SECRET_TOKEN` (verifies incoming chatbot webhooks)
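
A minimal sketch of loading these values at startup and using `ZOOM_SECRET_TOKEN` to check a webhook. The function names are hypothetical. The signing scheme (HMAC-SHA256 over `v0:{timestamp}:{body}`, sent in the `x-zm-signature` and `x-zm-request-timestamp` headers) is an assumption to confirm against Zoom's current webhook docs.

```python
import hashlib
import hmac
import os
from typing import Dict, Mapping, Optional

REQUIRED = ("ZOOM_CLIENT_ID", "ZOOM_CLIENT_SECRET")
CHATBOT_ONLY = ("ZOOM_BOT_JID", "ZOOM_SECRET_TOKEN")


def load_secrets(chatbot: bool, env: Optional[Mapping[str, str]] = None) -> Dict[str, str]:
    """Hypothetical helper: read credentials and fail fast if any are unset or empty."""
    source = os.environ if env is None else env
    names = REQUIRED + (CHATBOT_ONLY if chatbot else ())
    missing = [name for name in names if not source.get(name)]
    if missing:
        # Report names only, so secret values never reach the logs.
        raise RuntimeError("Missing environment variables: " + ", ".join(missing))
    return {name: source[name] for name in names}


def is_valid_signature(secret_token: str, timestamp: str, raw_body: bytes, signature: str) -> bool:
    """Hypothetical helper: recompute the signature and compare it to the header value."""
    # Assumption: Zoom signs "v0:{timestamp}:{body}" and sends "v0=" plus the hex digest.
    message = b"v0:" + timestamp.encode() + b":" + raw_body
    digest = hmac.new(secret_token.encode(), message, hashlib.sha256).hexdigest()
    # Constant-time comparison avoids leaking how many characters matched.
    return hmac.compare_digest(("v0=" + digest).encode(), signature.encode())
```

Pass the raw request bytes rather than re-serialized JSON, since any change in whitespace or key order produces a different digest.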

## Recommended Production Setup

- Run behind a reverse proxy that terminates TLS.
- Use a persistent store, so state survives restarts and redeploys, for:
  - OAuth tokens (Team Chat API)
  - installation state (Chatbot API)
  - idempotency keys for webhooks (so a redelivered event is not processed twice)
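
One way to persist idempotency keys is sketched here, with SQLite standing in for whichever store you run. The table, class, and function names are hypothetical, and the caller passes in the key that identifies the event.

```python
import sqlite3
from typing import Callable


class IdempotencyStore:
    """Hypothetical store that records which webhook deliveries were already claimed."""

    def __init__(self, path: str) -> None:
        self._db = sqlite3.connect(path)
        with self._db:
            self._db.execute(
                "CREATE TABLE IF NOT EXISTS processed_webhooks (event_key TEXT PRIMARY KEY)"
            )

    def claim(self, event_key: str) -> bool:
        # The primary key makes the insert a no-op for duplicates (rowcount is 0).
        with self._db:
            cursor = self._db.execute(
                "INSERT OR IGNORE INTO processed_webhooks (event_key) VALUES (?)",
                (event_key,),
            )
        return cursor.rowcount == 1

    def release(self, event_key: str) -> None:
        with self._db:
            self._db.execute(
                "DELETE FROM processed_webhooks WHERE event_key = ?", (event_key,)
            )


def handle_once(store: IdempotencyStore, event_key: str, raw_body: bytes, handler: Callable[[bytes], None]) -> bool:
    """Run handler for a new delivery; return False for a duplicate."""
    if not store.claim(event_key):
        return False
    try:
        handler(raw_body)
    except Exception:
        # Drop the claim so a later redelivery can be processed.
        store.release(event_key)
        raise
    return True
```

Claiming with a single insert avoids the race in a separate "check, then write". If the process dies mid-handler the claim remains, so a production version would likely add a status column or an expiry.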

## Local Testing

- Use a tunneling tool to expose your local server at a public HTTPS URL that Zoom can send webhooks to.
- Keep separate "dev" and "prod" apps, each with its own credentials and webhook URL, so iterating does not break production.
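
A minimal sketch of that split, assuming one untracked env file per app. The `.env.dev` / `.env.prod` file names, the `/zoom/webhook` path, and the function names are hypothetical; the URL check catches the common mistake of registering a local address instead of the tunnel address.

```python
from pathlib import Path
from typing import Dict
from urllib.parse import urlsplit

WEBHOOK_PATH = "/zoom/webhook"  # hypothetical route
LOCAL_HOSTS = ("localhost", "127.0.0.1", "::1")


def read_env_file(app_env: str, directory: Path = Path(".")) -> Dict[str, str]:
    """Hypothetical helper: load the settings for exactly one app."""
    if app_env not in ("dev", "prod"):
        raise ValueError(f"Unknown app environment: {app_env}")
    values = {}
    # Assumption: plain NAME=value lines, with no quoting or interpolation.
    for line in (directory / f".env.{app_env}").read_text().splitlines():
        line = line.strip()
        if line and not line.startswith("#"):
            name, _, value = line.partition("=")
            values[name.strip()] = value.strip()
    return values


def webhook_url(public_base_url: str) -> str:
    """Hypothetical helper: build the URL to register, rejecting non-HTTPS or loopback hosts."""
    parts = urlsplit(public_base_url)
    if parts.scheme != "https" or not parts.hostname or parts.hostname in LOCAL_HOSTS:
        raise ValueError("Webhook base URL must be a public HTTPS address")
    return public_base_url.rstrip("/") + WEBHOOK_PATH
```

Add both env files to `.gitignore`, and keep `.env.prod` off development machines.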
