# Environment Setup

Complete guide to configuring your Zoom Team Chat development environment, obtaining credentials, and setting up your app.

## Prerequisites

- Zoom account
- Account owner, admin, or **Zoom for developers** role enabled

### Enable "Zoom for developers" Role

If you don't have owner/admin privileges:

1. Ask your admin to enable the **Zoom for developers** role
2. Navigate to: **User Management** → **Roles** → **Role Settings** → **Advanced features**
3. Enable **View** and **Edit** checkboxes for **Zoom for developers**

![Zoom for developers role](https://developers.zoom.us/img/nextImageExportOptimizer/UBF-role-prerequisite-opt-1080.WEBP)

## Step 1: Create Zoom App

### 1.1 Access App Marketplace

1. Go to [Zoom App Marketplace](https://marketplace.zoom.us/)
2. Click **Develop** → **Build App**

### 1.2 Select App Type

**Select**: **General App** (OAuth)

> ⚠️ **CRITICAL**: Do NOT select "Server-to-Server OAuth"
> 
> **Why**: Server-to-Server OAuth apps do NOT support the Team Chat and Chatbot features. Only a General App (OAuth) does.

## Step 2: Basic Information

On the **Basic Info** page, configure your app:

### 2.1 App Name

Update the auto-generated app name:
- Click the edit icon (pencil)
- Enter your app name (e.g., "My Team Chat Bot")
- Click outside the field to save

### 2.2 App Management Type

Choose how your app is managed:

| Type | Use Case | Recommendation |
|------|----------|----------------|
| **Admin-managed** | Company-wide bots, notifications, helpdesk | Recommended for chatbots |
| **User-managed** | Personal bots, individual user tools | For user-specific apps |

**For most chatbots**: Choose **Admin-managed**

**Important**: App management type affects available features and scopes. If you change it later, reconfirm your selected features and scopes.

### 2.3 App Credentials (Auto-generated)

The build flow automatically generates:

| Credential | Environment |
|------------|-------------|
| **Client ID** | Development & Production |
| **Client Secret** | Development & Production |

**Note**: Development and production each have their own Client ID and Client Secret. Always use an ID and secret from the same environment.

### 2.4 OAuth Information

#### OAuth Redirect URL (Required)

Enter your OAuth callback endpoint:

**Local development**:
```
http://YOUR_DEV_HOST:4000/auth/callback
```

**Production**:
```
https://yourdomain.com/auth/callback
```
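
The redirect URL is also sent as a parameter when a user starts authorization, so the value in your code should match the value entered here. The following is a minimal sketch of building that request, assuming the standard OAuth 2.0 authorization code parameters and the `https://zoom.us/oauth/authorize` endpoint (confirm it in the OAuth documentation). The helper name `build_authorize_url` is hypothetical.

```python
import secrets
from urllib.parse import urlencode

# Assumption: Zoom's authorization endpoint. Confirm in the OAuth documentation.
AUTHORIZE_URL = "https://zoom.us/oauth/authorize"


def build_authorize_url(client_id: str, redirect_uri: str, state: str) -> str:
    """Hypothetical helper: return the URL that starts the OAuth flow."""
    query = urlencode({
        "response_type": "code",       # authorization code grant
        "client_id": client_id,
        "redirect_uri": redirect_uri,  # should match the URL configured in the app
        "state": state,                # random value to compare in the callback
    })
    return f"{AUTHORIZE_URL}?{query}"


url = build_authorize_url(
    "your_client_id_here",
    "https://yourdomain.com/auth/callback",
    secrets.token_urlsafe(16),
)
print(url)
```

Storing `state` in the user's session and comparing it in the callback helps protect against cross-site request forgery.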

#### OAuth Allow Lists (Required)

Add every URL that Zoom should accept as a valid OAuth redirect, including the redirect URL entered above. Each entry can be a complete URL or a base URL.

**Examples**:
- Complete URL: `https://subdomain.domain.tld/path/oauth/callback`
- Base URL: `https://subdomain.domain.tld`

## Step 3: Enable Team Chat (Chatbot API Only)

> **Skip this step** if you're only using the Team Chat API (user-level messaging).

### 3.1 Navigate to Features Page

Go to **Features** page → **Surface** tab

### 3.2 Select Team Chat Product

In **Select where to use your app**, check **Team Chat**

### 3.3 Configure App URLs

| Field | Value | Example |
|-------|-------|---------|
| **Home URL** | Your app's home page | `https://yourdomain.com` |
| **Domain Allow List** | URLs the Zoom client should accept | `https://yourdomain.com` |

### 3.4 Enable Team Chat Subscription

Configure webhook settings:

| Field | Value | Example |
|-------|-------|---------|
| **Slash Command** | Command users type to invoke the bot | `/mybot` |
| **Bot Endpoint URL** | Webhook endpoint that receives bot events | `https://yourdomain.com/webhook` |

> **Critical**: Your bot will NOT appear in Team Chat unless you enable Team Chat Subscription!
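
To show how the two fields relate, here is a minimal sketch of routing a slash command that arrives at the Bot Endpoint URL. It assumes the event is named `bot_notification` and that `payload.cmd` holds the text typed after `/mybot`; check both against the webhook documentation. The `route_event` helper and the `help` and `echo` subcommands are hypothetical.

```python
import json
from typing import Optional

USAGE = "Usage: /mybot echo <text>"


def route_event(raw_body: bytes) -> Optional[str]:
    """Hypothetical router: return reply text, or None for other events."""
    event = json.loads(raw_body)
    # Assumption: slash commands arrive as "bot_notification" events.
    if event.get("event") != "bot_notification":
        return None
    # Assumption: payload.cmd is the text after the slash command.
    cmd = event.get("payload", {}).get("cmd", "").strip()
    name, _, args = cmd.partition(" ")
    if name in ("", "help"):
        return USAGE
    if name == "echo":
        return args
    return f"Unknown command: {name}"


body = b'{"event": "bot_notification", "payload": {"cmd": "echo hello"}}'
print(route_event(body))  # hello
```

The sketch only chooses the reply text; it does not cover the HTTP server or sending the reply.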

## Step 4: Get Credentials

### 4.1 App Credentials (Both APIs)

Navigate to **App Credentials** → **Development**:

| Credential | Where to Find |
|------------|---------------|
| **Client ID** | App Credentials → Development |
| **Client Secret** | App Credentials → Development (Click "View") |
| **Account ID** (Chatbot API only) | App Credentials → Development |

### 4.2 Bot JID (Chatbot API Only)

> **Note**: The Bot JID appears only AFTER you enable Chatbot in the Features tab.

**To find Bot JID**:

1. Go to **Features** tab in left sidebar
2. Ensure **Chatbot** toggle is **ON**
3. Click **Chatbot** section to expand
4. Scroll to **Bot Credentials** section
5. You'll see two JIDs:
   - **Bot JID (Development)**: Use for testing
   - **Bot JID (Production)**: Use for live apps

**Example format**: `v1abc123xyz@xmpp.zoom.us`
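
A quick shape check can catch a truncated or mis-pasted JID at startup. This sketch assumes, based only on the sample value above, that a Bot JID is a non-empty local part followed by `@xmpp.zoom.us`. The `looks_like_bot_jid` helper is hypothetical.

```python
import re

# Assumption: pattern inferred from the sample JID, not from a specification.
JID_PATTERN = re.compile(r"[^@\s]+@xmpp\.zoom\.us")


def looks_like_bot_jid(value: str) -> bool:
    """Hypothetical check: True if the whole string has the expected shape."""
    return JID_PATTERN.fullmatch(value) is not None


print(looks_like_bot_jid("v1abc123xyz@xmpp.zoom.us"))  # True
print(looks_like_bot_jid("v1abc123xyz"))               # False
```

A shape check cannot tell a development JID from a production one, so confirm which value you copied.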

### 4.3 Webhook Secret Token (Chatbot API Only)

Navigate to **Features** → **Team Chat Subscriptions** → **Secret Token**

This token is used to verify webhook signatures.
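
A minimal sketch of that verification follows. It assumes an HMAC-SHA256 over the string `v0:{timestamp}:{raw body}`, with the timestamp taken from an `x-zm-request-timestamp` header and the result compared to a `v0=`-prefixed `x-zm-signature` header. Confirm the header names and message format in the webhook documentation. Both function names are hypothetical.

```python
import hashlib
import hmac


def compute_signature(secret_token: str, timestamp: str, raw_body: bytes) -> str:
    """Hypothetical helper: build the expected signature header value."""
    # Assumption: the signed message is "v0:{timestamp}:{raw body}".
    message = b"v0:" + timestamp.encode() + b":" + raw_body
    digest = hmac.new(secret_token.encode(), message, hashlib.sha256).hexdigest()
    return f"v0={digest}"


def verify_signature(secret_token: str, timestamp: str,
                     raw_body: bytes, received: str) -> bool:
    """Hypothetical helper: compare signatures in constant time."""
    expected = compute_signature(secret_token, timestamp, raw_body)
    return hmac.compare_digest(expected.encode(), received.encode())


body = b'{"event": "example"}'
signature = compute_signature("your_webhook_secret_token", "1700000000", body)
print(verify_signature("your_webhook_secret_token", "1700000000", body, signature))  # True
print(verify_signature("wrong_token", "1700000000", body, signature))                # False
```

The sketch hashes the raw request bytes because parsing and re-serializing JSON can change whitespace or key order, which changes the digest.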

### 4.4 Credentials Summary

| Credential | Team Chat API | Chatbot API | Location |
|------------|---------------|-------------|----------|
| Client ID | ✅ Required | ✅ Required | App Credentials → Development |
| Client Secret | ✅ Required | ✅ Required | App Credentials → Development |
| Account ID | ❌ | ✅ Required | App Credentials → Development |
| Bot JID | ❌ | ✅ Required | Features → Chatbot → Bot Credentials |
| Secret Token | ❌ | ✅ Required | Features → Team Chat Subscriptions |
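
The table above can be turned into a startup check that reports what is still missing. This sketch reuses the variable names from Step 6; the `team_chat` and `chatbot` keys and the `missing_credentials` helper are hypothetical.

```python
from typing import Mapping

SHARED = ["ZOOM_CLIENT_ID", "ZOOM_CLIENT_SECRET"]

# Hypothetical keys; each list mirrors one column of the summary table.
REQUIRED = {
    "team_chat": SHARED,
    "chatbot": SHARED + [
        "ZOOM_ACCOUNT_ID",
        "ZOOM_BOT_JID",
        "ZOOM_VERIFICATION_TOKEN",  # holds the webhook Secret Token
    ],
}


def missing_credentials(api: str, env: Mapping[str, str]) -> list:
    """Hypothetical helper: list required variables that are unset or empty."""
    return [name for name in REQUIRED[api] if not env.get(name)]


sample = {"ZOOM_CLIENT_ID": "id", "ZOOM_CLIENT_SECRET": "secret"}
print(missing_credentials("team_chat", sample))  # []
print(missing_credentials("chatbot", sample))
# ['ZOOM_ACCOUNT_ID', 'ZOOM_BOT_JID', 'ZOOM_VERIFICATION_TOKEN']
```

In an app, pass `os.environ` as `env` and exit early if the list is not empty.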

## Step 5: Configure Scopes

Navigate to **Scopes** page in your app.

### Team Chat API Scopes

Manually add these scopes:

- `chat_message:write` - Send messages
- `chat_message:read` - Read messages
- `chat_channel:read` - List channels
- `chat_channel:write` - Create/manage channels

### Chatbot API Scopes

When you enable Team Chat Subscription, these scopes are **automatically added**:

- `imchat:bot` - Basic chatbot functionality
- `team_chat:read:list_user_channels:admin` - List channels
- `team_chat:read:list_members:admin` - List members
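
After authorization, you can compare the scopes a token was granted with the lists above. This sketch assumes the token response includes a space-separated `scope` string, as defined by OAuth 2.0. The `missing_scopes` helper is hypothetical.

```python
TEAM_CHAT_SCOPES = {
    "chat_message:write",
    "chat_message:read",
    "chat_channel:read",
    "chat_channel:write",
}

CHATBOT_SCOPES = {
    "imchat:bot",
    "team_chat:read:list_user_channels:admin",
    "team_chat:read:list_members:admin",
}


def missing_scopes(required: set, granted: str) -> list:
    """Hypothetical helper: list required scopes absent from a token response."""
    # Assumption: `granted` is the space-separated "scope" field.
    return sorted(required - set(granted.split()))


print(missing_scopes(TEAM_CHAT_SCOPES, "chat_message:write chat_channel:read"))
# ['chat_channel:write', 'chat_message:read']
```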

## Step 6: Create .env File

### For Team Chat API (User-Level)

```bash
# .env file
ZOOM_CLIENT_ID=your_client_id_here
ZOOM_CLIENT_SECRET=your_client_secret_here
ZOOM_REDIRECT_URI=http://YOUR_DEV_HOST:4000/auth/callback

PORT=4000
```

### For Chatbot API (Bot-Level)

```bash
# .env file
ZOOM_CLIENT_ID=your_client_id_here
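ZOOM_CLIENT_SECRET=your_client_secret_here
ZOOM_REDIRECT_URI=http://YOUR_DEV_HOST:4000/auth/callback
ZOOM_BOT_JID=v1abc123xyz@xmpp.zoom.us
# Set to the webhook Secret Token from Step 4.3
ZOOM_VERIFICATION_TOKEN=your_webhook_secret_token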
ZOOM_ACCOUNT_ID=your_account_id

PORT=4000
```

### .env.example Template

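Create this file in your project root. Commit `.env.example` with the secrets left blank, and keep the real `.env` out of version control (add it to `.gitignore`):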

```bash
# Zoom App Credentials (Required for both APIs)
ZOOM_CLIENT_ID=
ZOOM_CLIENT_SECRET=
ZOOM_REDIRECT_URI=http://YOUR_DEV_HOST:4000/auth/callback

# Chatbot Credentials (Required for Chatbot API only)
ZOOM_BOT_JID=
# Set to the webhook Secret Token from Step 4.3
ZOOM_VERIFICATION_TOKEN=
ZOOM_ACCOUNT_ID=

# Server Configuration
PORT=4000
```
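
The `.env` file has no effect until your app loads it. Most projects use a dotenv library for this; the following dependency-free sketch shows the idea, assuming only the simple `KEY=value` lines and full-line `#` comments used above (no quoting or multi-line values). Both function names are hypothetical.

```python
import os
from pathlib import Path


def parse_env(text: str) -> dict:
    """Hypothetical parser for simple KEY=value lines."""
    values = {}
    for line in text.splitlines():
        line = line.strip()
        # Skip blank lines, full-line comments, and lines without "=".
        if not line or line.startswith("#") or "=" not in line:
            continue
        # Split on the first "=" only, so values may contain "=".
        key, _, value = line.partition("=")
        values[key.strip()] = value.strip()
    return values


def load_env(path: str = ".env") -> None:
    """Hypothetical loader: variables already set in the environment win."""
    for key, value in parse_env(Path(path).read_text()).items():
        os.environ.setdefault(key, value)


print(parse_env("# Server Configuration\nPORT=4000\nZOOM_BOT_JID="))
# {'PORT': '4000', 'ZOOM_BOT_JID': ''}
```

Using `setdefault` lets a production host supply its own credentials through real environment variables without being overridden by a file.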

## Step 7: Test Your App

On the **Local Test** page:

### 7.1 Add App to Your Account

1. Click **Add App Now**
2. Click **Allow** to authorize the app
3. You'll be redirected to your OAuth redirect URL
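
In the authorization code flow, that redirect carries a `code` query parameter that your callback exchanges for tokens. This sketch builds the exchange request without sending it. It assumes the `https://zoom.us/oauth/token` endpoint, HTTP Basic authentication with the Client ID and Client Secret, and the standard OAuth 2.0 form fields; confirm these in the OAuth documentation. The `build_token_request` helper is hypothetical.

```python
import base64
from urllib.parse import parse_qs, urlencode, urlsplit
from urllib.request import Request

# Assumption: Zoom's token endpoint. Confirm in the OAuth documentation.
TOKEN_URL = "https://zoom.us/oauth/token"


def build_token_request(callback_url: str, client_id: str,
                        client_secret: str, redirect_uri: str) -> Request:
    """Hypothetical helper: turn the callback URL into a token request."""
    # Raises KeyError if the redirect did not include a code.
    code = parse_qs(urlsplit(callback_url).query)["code"][0]
    basic = base64.b64encode(f"{client_id}:{client_secret}".encode()).decode()
    body = urlencode({
        "grant_type": "authorization_code",
        "code": code,
        "redirect_uri": redirect_uri,  # same value used to start the flow
    }).encode()
    headers = {
        "Authorization": f"Basic {basic}",
        "Content-Type": "application/x-www-form-urlencoded",
    }
    return Request(TOKEN_URL, data=body, headers=headers, method="POST")


request = build_token_request(
    "https://yourdomain.com/auth/callback?code=example_code",
    "your_client_id_here",
    "your_client_secret_here",
    "https://yourdomain.com/auth/callback",
)
print(request.get_method(), request.full_url)  # POST https://zoom.us/oauth/token
```

Passing the request to `urllib.request.urlopen` would send it. Keep this exchange on the server so the Client Secret never reaches the browser.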

### 7.2 Preview App Listing

Click **Preview Your App Listing Page** to see how your app appears in the marketplace.

### 7.3 Share with Team Members

To share your app with other users on your account:

1. Go to **Authorization URL** section
2. Click **Generate**
3. Click **Copy**
4. Share the URL with your team members

> **Note**: Beta apps can only be installed by members of the developer's Zoom account (security restriction).

## Common Setup Issues

| Issue | Cause | Solution |
|-------|-------|----------|
| Bot JID not visible | Chatbot feature not enabled | Go to Features tab, toggle Chatbot ON |
| Can't find Secret Token | Team Chat Subscription not enabled | Enable Team Chat Subscription in Features → Surface |
| OAuth redirect error | Redirect URL not in allow list | Add full redirect URL to OAuth allow lists |
| Scopes not appearing | Wrong app type | Verify you created General App (OAuth), not S2S |
| App can't be added | Missing required configuration | Complete all steps in Basic Info and Features |

## Verification Checklist

Before proceeding to development, verify:

- [ ] Created **General App (OAuth)** (not Server-to-Server)
- [ ] Selected appropriate App Management Type
- [ ] Configured OAuth redirect URL
- [ ] Added URLs to OAuth allow lists
- [ ] Enabled Team Chat in Surface tab (for chatbots)
- [ ] Configured Team Chat Subscription (for chatbots)
- [ ] Added all required scopes
- [ ] Obtained all required credentials
- [ ] Created .env file with credentials
- [ ] Successfully added app to your account

## Next Steps

### For Team Chat API

1. [Authentication Flows](authentication.md) - Understand OAuth
2. [OAuth Setup Example](../examples/oauth-setup.md) - Implement OAuth
3. [Send Message Example](../examples/send-message.md) - Send first message

### For Chatbot API

1. [Webhook Architecture](webhooks.md) - Understand webhooks
2. [Chatbot Setup Example](../examples/chatbot-setup.md) - Build your bot
3. [Message Cards Reference](../references/message-cards.md) - Create rich messages

## Resources

- [Zoom App Marketplace](https://marketplace.zoom.us/)
- [OAuth Documentation](https://developers.zoom.us/docs/integrations/oauth/)
- [Chatbot Documentation](https://developers.zoom.us/docs/team-chat/chatbot/extend/)
- [Using Role Management](https://support.zoom.us/hc/en-us/articles/115001078646)
