# Message Card Structure (Chatbot API)

Chatbot messages are JSON payloads with a card-like structure, often called "message cards".

## High-Level Shape

- `content.head`: title and optional subheading
- `content.body`: array of blocks, including:
  - `message` blocks for text
  - `fields` blocks for key/value rows
  - `actions` blocks for buttons
  - `attachments` blocks for images/links
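
The shape above can be sketched as a card with one block of each kind. Only `content.head`, `content.body`, the four block names, and the button `value` come from this page. The inner keys (`type`, `text`, `sub_head`, `items`, `key`, the field `value`, `img_url`, `resource_url`) are assumptions to check against `../references/message-cards.md`, and all sample text and URLs are hypothetical.

```python
import json

# Assumption: inner key names are illustrative; confirm them in the component reference.
card = {
    "content": {
        # Title plus the optional subheading.
        "head": {"text": "Deploy request", "sub_head": {"text": "Needs approval"}},
        "body": [
            # Plain text.
            {"type": "message", "text": "A new build is ready to ship."},
            # Key/value rows.
            {"type": "fields", "items": [{"key": "Environment", "value": "staging"}]},
            # Buttons, each with a value that identifies it.
            {
                "type": "actions",
                "items": [
                    {"text": "Approve", "value": "approve"},
                    {"text": "Reject", "value": "reject"},
                ],
            },
            # Image and link (hypothetical placeholder URLs).
            {
                "type": "attachments",
                "img_url": "https://example.com/build.png",
                "resource_url": "https://example.com/build",
            },
        ],
    }
}

# Serialize with a JSON library so quoting and escaping are handled for you.
payload = json.dumps(card, indent=2)
print(payload)
```

This sketch covers only the `content` object, not the rest of the send request.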

## Where To Look

- Component reference: `../references/message-cards.md`

## Common Pitfalls

- Every button must include a `value` that your handler can route on when the interaction webhook arrives.
- Many issues that look like "Zoom didn't render my card" are caused by an invalid JSON shape; validate your payload before sending it.
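
Both pitfalls can be guarded against in code. This is a minimal sketch of a pre-send shape check and a dispatcher keyed on the button `value`, assuming blocks use a `type` key and buttons live under `items`. The helpers `validate_card` and `route_action`, the `HANDLERS` table, and its values are hypothetical. The check covers only the four block types listed on this page, so it is not a full schema.

```python
# Only the block types listed on this page; extend the tuple if you use others.
KNOWN_BLOCK_TYPES = ("message", "fields", "actions", "attachments")


def validate_card(payload: dict) -> list[str]:
    """Hypothetical pre-send check. Returns shape errors; an empty list means none were found."""
    content = payload.get("content")
    if not isinstance(content, dict):
        return ["content must be an object"]

    errors = []
    if "head" in content and not isinstance(content["head"], dict):
        errors.append("content.head must be an object")

    body = content.get("body")
    if not isinstance(body, list):
        return errors + ["content.body must be an array"]

    for i, block in enumerate(body):
        # Assumption: each block names its kind in a "type" key.
        if not isinstance(block, dict) or block.get("type") not in KNOWN_BLOCK_TYPES:
            errors.append(f"body[{i}] is not a known block type")
            continue
        if block["type"] != "actions":
            continue
        # Assumption: buttons are listed under "items".
        items = block.get("items")
        if not isinstance(items, list):
            errors.append(f"body[{i}].items must be an array")
            continue
        for j, button in enumerate(items):
            if not isinstance(button, dict) or not button.get("value"):
                errors.append(f"body[{i}].items[{j}] is missing a value")
    return errors


# Hypothetical handlers, keyed by the value set on each button.
HANDLERS = {
    "approve": lambda: "approved",
    "reject": lambda: "rejected",
}


def route_action(value: str) -> str:
    """Dispatch on the clicked button's value, already extracted from the webhook payload."""
    handler = HANDLERS.get(value)
    return handler() if handler else f"unhandled action: {value}"


# A button without a value is reported before the message is sent.
bad_card = {"content": {"body": [{"type": "actions", "items": [{"text": "Approve"}]}]}}
print(validate_card(bad_card))  # ['body[0].items[0] is missing a value']
print(route_action("approve"))  # approved
```

Routing on `value` instead of the button label means the visible text can change without breaking the handler.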

