# Security Best Practices

## Webhooks

- Verify every incoming webhook request using Zoom’s verification mechanism for Team Chat subscriptions, and reject any request that fails the check.
- Treat webhook payloads as untrusted input; validate fields before using them.
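
Both checks can be sketched as below. This is a minimal illustration that assumes an HMAC-SHA256 scheme: the signature has the form `v0=<hex digest>`, it is computed over `v0:<timestamp>:<raw body>` with the app's secret token, and the timestamp is in Unix seconds. The signature format, the `event` and `payload` field names, the 5-minute window, and the function names are all assumptions; confirm them against Zoom's current webhook documentation.

```python
import hashlib
import hmac
import json
import time
from typing import Optional, Tuple

MAX_SKEW_SECONDS = 300  # Assumption: 5-minute replay window.


def verify_signature(secret: str, timestamp: str, raw_body: bytes,
                     signature: str, now: Optional[int] = None) -> bool:
    """Hypothetical helper: True only for a fresh, correctly signed request."""
    try:
        sent_at = int(timestamp)  # Assumption: Unix seconds.
    except ValueError:
        return False

    # Reject requests outside the time window to limit replay attacks.
    current = int(time.time()) if now is None else now
    if abs(current - sent_at) > MAX_SKEW_SECONDS:
        return False

    # Assumption: the signed message is "v0:<timestamp>:<raw body>".
    message = b"v0:" + timestamp.encode() + b":" + raw_body
    digest = hmac.new(secret.encode(), message, hashlib.sha256).hexdigest()

    # Constant-time comparison avoids leaking the digest through timing.
    return hmac.compare_digest(("v0=" + digest).encode(), signature.encode())


def parse_event(raw_body: bytes) -> Tuple[str, dict]:
    """Hypothetical helper: check the payload shape, raising ValueError if invalid."""
    data = json.loads(raw_body)  # Malformed JSON raises a ValueError subclass.
    if not isinstance(data, dict):
        raise ValueError("body must be a JSON object")

    # Assumption: top-level fields are named "event" and "payload".
    event, payload = data.get("event"), data.get("payload")
    if not isinstance(event, str) or not event:
        raise ValueError("missing or invalid 'event'")
    if not isinstance(payload, dict):
        raise ValueError("missing or invalid 'payload'")
    return event, payload
```

The sketch verifies the raw bytes before parsing, because re-serializing parsed JSON can change whitespace or key order and break the signature match.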

## OAuth

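- Store refresh tokens securely: encrypt them at rest and keep the encryption key separate from the token store.
- Rotate client secrets immediately if they leak.
- Use least-privilege scopes: request only the scopes the app actually needs.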
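
One way to keep scopes minimal is to compare what a token was granted with what the app needs. The sketch below assumes the token response carries a space-delimited `scope` string, as OAuth 2.0 defines it. The scope names and the `audit_scopes` helper are hypothetical placeholders, not real Zoom scopes or APIs.

```python
from typing import FrozenSet, Set, Tuple

# Hypothetical scope names; replace with the scopes your app really uses.
REQUIRED_SCOPES = frozenset({"example:read", "example:write"})


def audit_scopes(granted: str,
                 required: FrozenSet[str] = REQUIRED_SCOPES) -> Tuple[Set[str], Set[str]]:
    """Hypothetical helper: return (missing, excess) scopes for a token."""
    # Assumption: scopes arrive as one space-delimited string.
    granted_set = set(granted.split())
    missing = set(required) - granted_set  # Needed but not granted.
    excess = granted_set - set(required)   # Granted but not needed.
    return missing, excess


missing, excess = audit_scopes("example:read example:admin")
```

A non-empty `missing` set suggests some API calls will fail, while a non-empty `excess` set points to scopes that could be removed from the app configuration.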

## Operational

- Rate-limit your webhook endpoint.
- Log request IDs and correlation IDs, but never log tokens or personally identifiable information (PII).
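
A minimal sketch of both practices follows, using an in-memory token bucket for rate limiting and an allowlist for log fields. The choice of algorithm, the limits, the field names, and the `TokenBucket` and `safe_log_fields` names are illustrative assumptions.

```python
import threading
import time
from typing import Callable

# Assumption: only these hypothetical fields are safe to write to logs.
LOGGABLE_FIELDS = ("request_id", "correlation_id", "event", "status")


class TokenBucket:
    """Hypothetical limiter: bursts up to `capacity`, refilled at `rate` per second."""

    def __init__(self, rate: float, capacity: int,
                 clock: Callable[[], float] = time.monotonic) -> None:
        self.rate = rate
        self.capacity = capacity
        self.clock = clock
        self.tokens = float(capacity)  # Start full.
        self.updated = clock()
        self.lock = threading.Lock()

    def allow(self) -> bool:
        with self.lock:
            now = self.clock()
            # Refill for the elapsed time, never exceeding capacity.
            refill = (now - self.updated) * self.rate
            self.tokens = min(float(self.capacity), self.tokens + refill)
            self.updated = now
            if self.tokens >= 1.0:
                self.tokens -= 1.0
                return True
            return False  # The caller would typically respond with HTTP 429.


def safe_log_fields(context: dict) -> dict:
    """Hypothetical helper: keep allowlisted keys and drop everything else."""
    return {key: context[key] for key in LOGGABLE_FIELDS if key in context}


limiter = TokenBucket(rate=10.0, capacity=20)  # Assumption: example limits.
```

An allowlist fails safe: a newly added sensitive field stays out of the logs until someone opts it in. The bucket is per process, so a multi-instance deployment would likely need a shared store or gateway-level limiting instead.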

