# Webhook Architecture

Complete guide to understanding and implementing Zoom Team Chat webhooks for interactive chatbots.

## Overview

Webhooks are HTTP POST requests that Zoom sends to your **Bot Endpoint URL** when specific events occur (slash commands, button clicks, form submissions, etc.).

### How It Works

```
User action in Zoom → Zoom sends webhook → Your server processes → Send response
```

**Example flow**:
```
1. User types "/weather San Francisco" in Zoom Team Chat
2. Zoom sends POST request to your Bot Endpoint URL
3. Your server receives webhook with payload.cmd = "San Francisco"
4. Your server calls weather API
5. Your server sends chatbot message back with weather data
```
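
Steps 3-5 can be sketched as a small function that turns the webhook body into a reply. This is a minimal sketch: `lookupWeather`, `buildWeatherReply`, and the account ID are hypothetical, and the reply reuses the `body: [{ type, text }]` shape from the handlers on this page.

```javascript
// Hypothetical stand-in for the weather API call in step 4
function lookupWeather(city) {
  return `Weather for ${city}: (API result goes here)`;
}

// Hypothetical helper: reads payload.cmd (step 3) and describes the reply (step 5)
function buildWeatherReply(body) {
  const { toJid, accountId, cmd } = body.payload;
  return {
    toJid,
    accountId,
    content: { body: [{ type: 'message', text: lookupWeather(cmd) }] }
  };
}

const reply = buildWeatherReply({
  event: 'bot_notification',
  payload: {
    accountId: 'example-account', // hypothetical value
    toJid: 'channel@conference.xmpp.zoom.us',
    cmd: 'San Francisco'
  }
});

console.log(reply.content.body[0].text);
// Weather for San Francisco: (API result goes here)
```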

## Webhook Lifecycle

### Setup (One-time)

1. **Configure Bot Endpoint URL** in Zoom Marketplace:
   - Development: `https://abc123.ngrok.io/webhook`
   - Production: `https://yourdomain.com/webhook`

2. **Verify endpoint** - Zoom sends a validation request when you save the URL

### Runtime (Per Event)

```
User action → Zoom webhook → Your handler → Response
```

## Webhook Events

| Event | Trigger | When It Fires |
|-------|---------|---------------|
| `endpoint.url_validation` | URL configured/changed | Setup only |
| `bot_installed` | Bot added to account | Installation |
| `bot_notification` | User messages bot or uses slash command | User interaction |
| `interactive_message_actions` | Button clicked | User clicks button |
| `chat_message.submit` | Form submitted | User submits form |
| `app_deauthorized` | Bot removed from account | Uninstallation |

**See**: [Webhook Events Reference](../references/webhook-events.md) for the complete event catalog

## Webhook Structure

### Request Headers

Every webhook includes these headers:

```javascript
{
  'x-zm-signature': 'v0=abc123...',          // Signature for verification
  'x-zm-request-timestamp': '1234567890',    // Unix timestamp
  'content-type': 'application/json'
}
```

### Request Body

```javascript
{
  "event": "bot_notification",  // Event type
  "payload": {                   // Event-specific data
    "accountId": "...",
    "toJid": "...",
    "cmd": "...",
    // ... more fields
  }
}
```
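
Because only `event` and `payload` are shared across event types, it can help to check that envelope once before dispatching. A minimal sketch, assuming a hypothetical `parseWebhookEnvelope` helper that treats a missing `payload` as an empty object:

```javascript
// Hypothetical helper: validates the shared { event, payload } envelope
function parseWebhookEnvelope(rawBody) {
  const body = JSON.parse(rawBody); // Throws SyntaxError on malformed JSON

  if (body === null || typeof body !== 'object' || typeof body.event !== 'string') {
    throw new Error('Webhook body has no event name');
  }

  // Assumption: default to {} so handlers can destructure fields safely
  return { event: body.event, payload: body.payload ?? {} };
}

const envelope = parseWebhookEnvelope('{"event":"bot_notification","payload":{"cmd":"help"}}');
console.log(envelope.event, envelope.payload.cmd); // bot_notification help
```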

## Webhook Verification

**CRITICAL**: Always verify webhook signatures to prevent unauthorized requests.

### Why Verify?

Without verification, anyone can send fake webhooks to your endpoint, potentially:
- Triggering unauthorized actions
- Causing denial-of-service attacks
- Accessing sensitive data

### Verification Algorithm

```javascript
const crypto = require('crypto');

function verifyZoomWebhookSignature(req) {
  const signature = req.headers['x-zm-signature'];
  const timestamp = req.headers['x-zm-request-timestamp'];
  const secretToken = process.env.ZOOM_VERIFICATION_TOKEN; // Secret token from Zoom Marketplace

  if (!signature || !timestamp) {
    throw new Error('Missing signature headers');
  }

  // Construct message
  const message = `v0:${timestamp}:${JSON.stringify(req.body)}`;

  // Calculate expected signature
  const expectedSignature = crypto
    .createHmac('sha256', secretToken)
    .update(message)
    .digest('hex');

  // Compare signatures
  if (signature !== `v0=${expectedSignature}`) {
    throw new Error('Invalid webhook signature');
  }

  return true;
}
```
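
`JSON.stringify(req.body)` re-serializes the parsed body, which may not reproduce the exact bytes that were received (whitespace, for example, is dropped). The sketch below signs the raw body instead. It assumes the signature covers the bytes as sent, and `verifyRawBody` is a hypothetical name.

```javascript
const crypto = require('crypto');

// Hypothetical variant: rawBody is the unparsed request body (string or Buffer)
function verifyRawBody(rawBody, headers, secretToken) {
  const signature = headers['x-zm-signature'];
  const timestamp = headers['x-zm-request-timestamp'];
  if (!signature || !timestamp) return false;

  // Assumption: the signed message is "v0:{timestamp}:" followed by the raw bytes
  const digest = crypto
    .createHmac('sha256', secretToken)
    .update(`v0:${timestamp}:`)
    .update(rawBody)
    .digest('hex');

  // Constant-time comparison; lengths must match first
  const expected = Buffer.from(`v0=${digest}`);
  const received = Buffer.from(signature);
  return expected.length === received.length && crypto.timingSafeEqual(expected, received);
}

// Parsing and re-serializing drops the space after the colon
const raw = '{"event": "test"}';
console.log(JSON.stringify(JSON.parse(raw)) === raw); // false
```

In Express, the raw bytes can be captured with `express.json({ verify: (req, res, buf) => { req.rawBody = buf; } })`.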

### Verification Flow

```
1. Extract signature and timestamp from headers
2. Construct message: "v0:{timestamp}:{JSON body}"
3. Calculate the hex-encoded HMAC-SHA256 of the message with the secret token
4. Compare "v0={hex digest}" with the x-zm-signature header
5. Accept if match, reject if mismatch
```
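
The timestamp is part of the signed message, but these steps never check its age, so a captured request would still verify if replayed later. One possible extra check is sketched here. It assumes the header is in seconds (as in the example header value), and both `isFreshTimestamp` and the 300-second window are illustrative choices, not Zoom requirements.

```javascript
// Hypothetical helper: rejects timestamps too far from the current time
// Assumptions: header is Unix seconds; the 300-second window is illustrative
function isFreshTimestamp(header, nowMs = Date.now(), maxSkewSeconds = 300) {
  const sentSeconds = Number(header);
  if (!header || !Number.isFinite(sentSeconds)) return false;

  // Math.abs tolerates small clock differences in either direction
  return Math.abs(nowMs / 1000 - sentSeconds) <= maxSkewSeconds;
}

const now = 1234567890 * 1000;
console.log(isFreshTimestamp('1234567830', now)); // true (60 seconds old)
console.log(isFreshTimestamp('1234567000', now)); // false (890 seconds old)
```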

## Webhook Handler Pattern

### Basic Handler

```javascript
app.post('/webhook', (req, res) => {
  try {
    // Step 1: Verify signature
    verifyZoomWebhookSignature(req);

    // Step 2: Extract event and payload
    const { event, payload } = req.body;

    // Step 3: Handle event
    switch (event) {
      case 'endpoint.url_validation':
        return handleUrlValidation(req, res);
      
      case 'bot_installed':
        return handleBotInstalled(payload, res);
      
      case 'bot_notification':
        return handleBotNotification(payload, res);
      
      case 'interactive_message_actions':
        return handleButtonClick(payload, res);
      
      case 'app_deauthorized':
        return handleBotUninstalled(payload, res);
      
      default:
        console.log('Unsupported event:', event);
        return res.status(200).json({ success: true });
    }
  } catch (error) {
    if (error.message.includes('signature')) {
      return res.status(401).json({ error: 'Invalid webhook signature' });
    }
    return res.status(500).json({ error: error.message });
  }
});
```
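
The `switch` calls `handleBotUninstalled`, which this page does not define. A minimal sketch follows. It assumes the `app_deauthorized` payload carries an `accountId` like the other events here (check the events reference for the actual field name), and the in-memory `accountState` map is a hypothetical stand-in for your database.

```javascript
// Hypothetical store: replace with your database
const accountState = new Map([['example-account', { installed: true }]]);

function handleBotUninstalled(payload, res) {
  // Assumption: the field is named accountId, as in the other payloads on this page
  const { accountId } = payload;

  // Map.delete returns false for unknown keys, so repeated deliveries are harmless
  const removed = accountState.delete(accountId);
  console.log('Bot removed for account:', accountId, { removed });

  return res.status(200).json({ success: true });
}
```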

## Event Handlers

### 1. URL Validation (`endpoint.url_validation`)

Zoom sends this when you configure or change your Bot Endpoint URL.

**Purpose**: Verify you control the endpoint

**Payload**:
```javascript
{
  "event": "endpoint.url_validation",
  "payload": {
    "plainToken": "xyz123abc"
  }
}
```

**Required Response**:
```javascript
{
  "plainToken": "xyz123abc",
  "encryptedToken": "hmac_sha256(plainToken, secret_token)"
}
```

**Implementation**:
```javascript
function handleUrlValidation(req, res) {
  const { plainToken } = req.body.payload;
  
  const encryptedToken = crypto
    .createHmac('sha256', process.env.ZOOM_VERIFICATION_TOKEN)
    .update(plainToken)
    .digest('hex');

  return res.status(200).json({
    plainToken,
    encryptedToken
  });
}
```
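
To check the response shape before saving the URL in Zoom Marketplace, the same calculation can be run without a server. In this sketch, `buildValidationResponse` and the secret value are hypothetical.

```javascript
const crypto = require('crypto');

// Hypothetical pure version of the handler's logic
function buildValidationResponse(plainToken, secretToken) {
  // The secret is the HMAC key; plainToken is the message
  const encryptedToken = crypto
    .createHmac('sha256', secretToken)
    .update(plainToken)
    .digest('hex');

  return { plainToken, encryptedToken };
}

const validation = buildValidationResponse('xyz123abc', 'example-secret');
console.log(validation.plainToken);            // xyz123abc
console.log(validation.encryptedToken.length); // 64 (hex-encoded SHA-256)
```

A token of any other length usually means the digest was not hex-encoded.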

### 2. Bot Installed (`bot_installed`)

Fired when someone adds your bot to their account.

**Payload**:
```javascript
{
  "event": "bot_installed",
  "payload": {
    "accountId": "...",
    "userId": "...",
    "timestamp": 1234567890
  }
}
```

**Use Case**: Initialize bot state, send welcome message

**Implementation**:
```javascript
async function handleBotInstalled(payload, res) {
  console.log('Bot installed for account:', payload.accountId);
  
  // Optional: Initialize database, send welcome message
  // await initializeBotForAccount(payload.accountId);
  
  return res.status(200).json({ success: true });
}
```

### 3. Bot Notification (`bot_notification`)

Fired when:
- A user sends a message to the bot via a slash command
- A user sends a direct message to the bot

**Payload**:
```javascript
{
  "event": "bot_notification",
  "payload": {
    "accountId": "...",
    "toJid": "channel@conference.xmpp.zoom.us",
    "robotJid": "bot@xmpp.zoom.us",
    "userJid": "user@xmpp.zoom.us",
    "cmd": "user's input text",
    "userName": "John Doe",
    "channelName": "Marketing",
    "timestamp": 1234567890
  }
}
```

**Key Fields**:
- `cmd` - User's input after the slash command
- `toJid` - Where to send the response (channel or DM)
- `accountId` - Account identifier

**Use Case**: Process commands, integrate LLM, send responses

**Implementation**:
```javascript
async function handleBotNotification(payload, res) {
  const { toJid, cmd, accountId, userName } = payload;
  
  console.log(`${userName} sent: ${cmd}`);
  
  // Process command (e.g., call LLM)
  const response = await processCommand(cmd);
  
  // Send response
  await sendChatbotMessage(toJid, accountId, {
    body: [{ type: 'message', text: response }]
  });
  
  return res.status(200).json({ success: true });
}
```
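
`processCommand` is left to your application. One possible sketch treats the first word of `cmd` as a subcommand; the `help` and `echo` subcommands are hypothetical examples.

```javascript
// Hypothetical subcommands for illustration
const commands = new Map([
  ['help', () => 'Commands: help, echo <text>'],
  ['echo', (args) => args.join(' ') || 'Nothing to echo']
]);

// Splits cmd on whitespace: first word selects the handler, the rest are arguments
function processCommand(cmd) {
  const [name, ...args] = cmd.trim().split(/\s+/);
  const handler = commands.get(name.toLowerCase());
  return handler ? handler(args) : `Unknown command: "${name}". Try "help".`;
}

console.log(processCommand('echo hello team')); // hello team
```

A `Map` avoids accidental matches on inherited object keys such as `constructor`, and `await` accepts both plain values and promises, so individual handlers can be async.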

### 4. Interactive Message Actions (`interactive_message_actions`)

Fired when a user clicks a button in a chatbot message.

**Payload**:
```javascript
{
  "event": "interactive_message_actions",
  "payload": {
    "accountId": "...",
    "toJid": "...",
    "actionItem": {
      "text": "Approve",
      "value": "approve"  // This is what you check
    },
    "messageId": "...",
    "userName": "John Doe"
  }
}
```

**Key Field**: `actionItem.value` - The value you defined for the clicked button

**Implementation**:
```javascript
async function handleButtonClick(payload, res) {
  const { actionItem, toJid, accountId, userName } = payload;
  
  console.log(`${userName} clicked: ${actionItem.value}`);
  
  switch (actionItem.value) {
    case 'approve':
      await sendChatbotMessage(toJid, accountId, {
        body: [{ type: 'message', text: '✅ Approved!' }]
      });
      break;
    
    case 'reject':
      await sendChatbotMessage(toJid, accountId, {
        body: [{ type: 'message', text: '❌ Rejected' }]
      });
      break;
    
    default:
      console.log('Unknown action:', actionItem.value);
  }
  
  return res.status(200).json({ success: true });
}
```
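
A bare `approve` value does not say which item was approved. Since you define the value, one option is to embed an identifier in it. The `action:id` format and `parseActionValue` below are hypothetical conventions for this sketch, not a Zoom format.

```javascript
// Hypothetical convention: "action" or "action:id"
function parseActionValue(value) {
  const separator = value.indexOf(':');
  if (separator === -1) {
    return { action: value, id: null };
  }
  // Split on the first colon only, so the id may itself contain colons
  return { action: value.slice(0, separator), id: value.slice(separator + 1) };
}

const parsed = parseActionValue('approve:42');
console.log(parsed.action, parsed.id); // approve 42
```

The handler would then `switch` on `action` and use `id` to look up the record.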

## Webhook Best Practices

### 1. Always Verify Signatures

```javascript
// ✅ GOOD
app.post('/webhook', (req, res) => {
  verifyZoomWebhookSignature(req);
  // ... handle event
});

// ❌ BAD
app.post('/webhook', (req, res) => {
  // No verification - vulnerable to fake webhooks!
});
```

### 2. Respond Quickly

Zoom expects a 200 response within 3 seconds.

```javascript
// ✅ GOOD - Respond immediately, process async
app.post('/webhook', (req, res) => {
  verifyZoomWebhookSignature(req);
  
  // Respond immediately
  res.status(200).json({ success: true });
  
  // Process asynchronously
  processWebhookAsync(req.body);
});

// ❌ BAD - Slow processing blocks response
app.post('/webhook', async (req, res) => {
  await slowLLMCall();  // May timeout!
  res.status(200).json({ success: true });
});
```
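
The ordering can be shown without a server. This sketch answers URL validation inline (its response must carry the tokens) and defers everything else until after the 200 is sent. `acknowledgeThenProcess`, its callbacks, and the fake `res` object are hypothetical.

```javascript
// Hypothetical dispatcher: acknowledge first, then run the slow work
function acknowledgeThenProcess(body, res, { validateUrl, processEvent }) {
  if (body.event === 'endpoint.url_validation') {
    return res.status(200).json(validateUrl(body.payload));
  }

  res.status(200).json({ success: true });

  // Deferred to a later event loop turn; catches sync throws and rejections
  setImmediate(() => {
    Promise.resolve()
      .then(() => processEvent(body))
      .catch((error) => console.error('Background processing failed:', error));
  });
}

// Fake response object that mimics res.status(...).json(...)
const res = {
  status() { return this; },
  json(payload) { console.log('responded', JSON.stringify(payload)); return this; }
};

acknowledgeThenProcess({ event: 'bot_notification', payload: {} }, res, {
  validateUrl: (payload) => payload,
  processEvent: async (body) => console.log('processed', body.event)
});
// responded {"success":true}
// processed bot_notification
```

Deferred in-process work is lost if the process exits after responding, so a durable queue may be a better fit for events you cannot afford to drop.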

### 3. Handle All Events Gracefully

```javascript
// ✅ GOOD - Handle unknown events
switch (event) {
  case 'bot_notification':
    return handleBotNotification(payload, res);
  default:
    console.log('Unsupported event:', event);
    return res.status(200).json({ success: true });
}

// ❌ BAD - Crash on unknown events
switch (event) {
  case 'bot_notification':
    return handleBotNotification(payload, res);
  // Missing default case - crashes on new events!
}
```

### 4. Log Webhook Activity

```javascript
app.post('/webhook', (req, res) => {
  const { event, payload } = req.body;
  
  console.log(`[Webhook] ${event}`, {
    timestamp: new Date().toISOString(),
    accountId: payload.accountId,
    userId: payload.userId
  });
  
  // ... handle event
});
```

### 5. Use Environment Variables

```javascript
// ✅ GOOD
const SECRET_TOKEN = process.env.ZOOM_VERIFICATION_TOKEN;

// ❌ BAD - Hardcoded secret
const SECRET_TOKEN = 'abc123xyz';
```
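
An unset variable is `undefined`, which only surfaces as an error when the first webhook arrives. A small startup check can fail earlier; `requireEnv` is a hypothetical helper in this sketch.

```javascript
// Hypothetical helper: throws at startup if a required variable is unset or empty
function requireEnv(name, env = process.env) {
  const value = env[name];
  if (!value) {
    throw new Error(`Missing required environment variable: ${name}`);
  }
  return value;
}

// A fake env is passed here for illustration; omit it to read process.env
const token = requireEnv('ZOOM_VERIFICATION_TOKEN', { ZOOM_VERIFICATION_TOKEN: 'example-secret' });
console.log(token); // example-secret
```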

## Testing Webhooks

### Local Development with ngrok

```bash
# Install ngrok
npm install -g ngrok

# Expose local server
ngrok http 4000

# Copy HTTPS URL to Zoom Marketplace
# Example: https://abc123.ngrok.io/webhook
```

### Manual Testing

```bash
WEBHOOK_BASE_URL="http://YOUR_DEV_HOST:4000"

# Test with curl (will fail signature verification - expected)
curl -X POST "$WEBHOOK_BASE_URL/webhook" \
  -H "Content-Type: application/json" \
  -d '{"event":"test"}'

# Expected response: 401 with {"error":"Invalid webhook signature"} (this is correct!)
```
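
To exercise the success path as well, you can sign a test request yourself with the same `v0:{timestamp}:{JSON body}` message. A minimal sketch, assuming Node.js 18+ (for the global `fetch`), a hypothetical `buildSignedRequest` helper, and both `WEBHOOK_BASE_URL` and `ZOOM_VERIFICATION_TOKEN` exported in your shell:

```javascript
const crypto = require('crypto');

// Hypothetical helper: builds fetch options with a valid signature for this secret
function buildSignedRequest(event, secretToken, timestamp = Math.floor(Date.now() / 1000)) {
  const body = JSON.stringify(event);
  const digest = crypto
    .createHmac('sha256', secretToken)
    .update(`v0:${timestamp}:${body}`)
    .digest('hex');

  return {
    method: 'POST',
    headers: {
      'content-type': 'application/json',
      'x-zm-request-timestamp': String(timestamp),
      'x-zm-signature': `v0=${digest}`
    },
    body
  };
}

// Sends the request only when both variables are set
const { WEBHOOK_BASE_URL, ZOOM_VERIFICATION_TOKEN } = process.env;
if (WEBHOOK_BASE_URL && ZOOM_VERIFICATION_TOKEN) {
  const request = buildSignedRequest({ event: 'test', payload: {} }, ZOOM_VERIFICATION_TOKEN);
  fetch(`${WEBHOOK_BASE_URL}/webhook`, request)
    .then(async (response) => console.log(response.status, await response.text()))
    .catch(console.error);
}
```

With the basic handler, the `test` event should pass verification and reach the `default` case, which returns 200.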

### Verify Webhook is Working

**Success indicators**:
1. Zoom successfully validates your endpoint URL
2. `bot_installed` event fires when you add the bot
3. `bot_notification` fires when you use a slash command
4. Button clicks trigger `interactive_message_actions`

## Common Webhook Issues

| Issue | Cause | Solution |
|-------|-------|----------|
| "Cannot GET /webhook" | Browser sends GET, webhook is POST | Normal - test with POST or Zoom |
| "Invalid webhook signature" | Wrong secret token | Verify `ZOOM_VERIFICATION_TOKEN` matches the secret token in Zoom Marketplace |
| URL validation fails | Response format incorrect | Return both `plainToken` and `encryptedToken` |
| No webhooks received | Wrong endpoint URL | Verify URL in Zoom Marketplace matches your server |
| Webhooks timeout | Slow response | Return 200 immediately, process async |

## Next Steps

- [Webhook Events Reference](../references/webhook-events.md) - Complete event catalog
- [Button Actions Example](../examples/button-actions.md) - Handle button clicks
- [Slash Commands Example](../examples/slash-commands.md) - Process slash commands
- [LLM Integration Example](../examples/llm-integration.md) - Integrate Claude/GPT

## Resources

- [Chatbot Webhook Events](https://developers.zoom.us/docs/api/chatbot/events/)
- [Webhook Verification](https://developers.zoom.us/docs/api/webhooks/#verify-webhook-events)
- [Chatbot Quickstart](https://github.com/zoom/chatbot-nodejs-quickstart)
