# Button Actions (Chatbot API)

When a user clicks a button in a message card, Zoom sends a webhook event to your app.

## Pattern

1. You send a card with `actions.items[]` where each button has a unique `value`.
2. When a user clicks a button, Zoom sends an `interactive_message_actions` event to your webhook endpoint.
3. Your handler reads the clicked button's `value` and routes on it.
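
The steps above can be sketched as two small functions: one builds the card content, the other handles the click event. This is a minimal sketch, assuming the card uses a `head`/`body` layout with `type` and `text` fields, and that the clicked button arrives at `payload.actionItem.value`; check both against the Chatbot API reference. The function names, button labels, and return values are hypothetical, and the HTTP layer and request verification are left out.

```python
def build_approval_card():
    """Step 1 (hypothetical helper): card content with a unique `value` per button."""
    # Assumption: the head/body layout and the `type`/`text` field names.
    return {
        "head": {"text": "Approval needed"},
        "body": [
            {
                "type": "actions",
                "items": [
                    {"text": "Approve", "value": "approve_request"},
                    {"text": "Reject", "value": "reject_request"},
                ],
            }
        ],
    }


def handle_webhook(event):
    """Steps 2 and 3 (hypothetical helper): filter on event type, route on `value`."""
    if event.get("event") != "interactive_message_actions":
        return None  # Not a button click.

    # Assumption: the clicked button is reported at payload.actionItem.
    value = event.get("payload", {}).get("actionItem", {}).get("value")
    if value == "approve_request":
        return "approved"
    if value == "reject_request":
        return "rejected"
    return None  # Missing or unknown value.


# Simulate a click on the first button, using the assumed payload shape.
first_button = build_approval_card()["body"][0]["items"][0]
click = {
    "event": "interactive_message_actions",
    "payload": {"actionItem": first_button},
}
print(handle_webhook(click))  # approved
```

Each `value` has to be unique because this handler uses nothing else to tell the buttons apart.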

## Routing Tip

Use a stable action ID as each button's `value`, so routing keeps working when the button label changes. For example:

- `approve_request`
- `reject_request`
- `open_ticket:123`
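
One way to route IDs like these is a lookup table keyed on the action name. This is a minimal sketch, assuming an `action:argument` convention in which everything after the first colon (the `123` in `open_ticket:123`) is an argument; the convention is the app's own choice rather than a Zoom requirement. `HANDLERS`, `route_action`, and the handler functions are hypothetical.

```python
# Hypothetical handlers; each receives the argument part of the ID, or None.
def approve_request(arg):
    return "approved"


def reject_request(arg):
    return "rejected"


def open_ticket(arg):
    if arg is None:
        raise ValueError("open_ticket needs a ticket ID")
    return f"opening ticket {arg}"


HANDLERS = {
    "approve_request": approve_request,
    "reject_request": reject_request,
    "open_ticket": open_ticket,
}


def route_action(value):
    """Hypothetical router: split `value` into action and argument, then dispatch."""
    # Assumption: only the first colon separates the action from its argument.
    action, _, arg = value.partition(":")
    handler = HANDLERS.get(action)
    if handler is None:
        return None  # Unknown action, e.g. a button on an outdated card.
    return handler(arg or None)


print(route_action("approve_request"))  # approved
print(route_action("open_ticket:123"))  # opening ticket 123
```

Splitting on the first colon only lets the argument itself contain colons, and a single `open_ticket` entry covers every ticket ID.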

