# Channel Management (Team Chat API)

Typical use cases:

- List the channels a user can see, so they can pick a destination.
- Create channels, where the API and the account's policy allow it.
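
Both use cases can be sketched as two small helpers. This is a minimal sketch, assuming the base URL `https://api.zoom.us/v2`, a `/chat/users/{userId}/channels` endpoint (`GET` to list, `POST` to create), `me` as the current-user alias, `page_size` / `next_page_token` pagination, a `channels` array in the list response, and `name` / `type` fields in the create body. Check these against the current API reference. The helper names (`http_request`, `list_channels`, `create_channel`) are hypothetical.

```python
import json
import urllib.parse
import urllib.request

BASE_URL = "https://api.zoom.us/v2"  # Assumption: verify against the API reference.


def http_request(method, path, token, params=None, body=None):
    """Hypothetical helper: send a bearer-authenticated request, return parsed JSON."""
    url = BASE_URL + path
    if params:
        url += "?" + urllib.parse.urlencode(params)
    data = json.dumps(body).encode("utf-8") if body is not None else None
    req = urllib.request.Request(
        url,
        data=data,
        method=method,
        headers={
            "Authorization": f"Bearer {token}",
            "Content-Type": "application/json",
        },
    )
    # urlopen raises urllib.error.HTTPError on 4xx/5xx responses.
    with urllib.request.urlopen(req, timeout=10) as resp:
        return json.load(resp)


def channels_path(user_id):
    """Hypothetical helper: build the assumed endpoint path, escaping the user ID."""
    return "/chat/users/" + urllib.parse.quote(user_id, safe="") + "/channels"


def list_channels(token, user_id="me", request=http_request):
    """Hypothetical helper: collect channels from every page of results."""
    channels = []
    params = {"page_size": 50}  # Assumed parameter name and an illustrative size.
    while True:
        page = request("GET", channels_path(user_id), token, params=params)
        channels.extend(page.get("channels", []))  # Assumed response field.
        next_token = page.get("next_page_token")  # Assumed pagination field.
        if not next_token:
            # An empty or absent token is treated as the last page.
            return channels
        params = {**params, "next_page_token": next_token}


def create_channel(token, name, channel_type, user_id="me", request=http_request):
    """Hypothetical helper: create a channel and return the parsed response."""
    # Assumed body fields; look up valid `type` values in the API reference.
    body = {"name": name, "type": channel_type}
    return request("POST", channels_path(user_id), token, body=body)
```

The loop keeps requesting pages until no token comes back, so a destination picker does not silently show only the first page. Passing `request` as a parameter lets you swap in a stub for tests.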

## Pitfalls

- Many "can't list channels" issues come from an access token that lacks the `chat_channel:read` scope.
- Admin policies may prevent channel creation, even when the token has the required scopes.
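
One way to tell these two pitfalls apart is to check the granted scopes first and only then suspect policy. This is a minimal sketch, assuming you kept the space-separated `scope` string from the OAuth token response. The `diagnose` helper and its messages are hypothetical; adjust the scope table if your app uses different scope names.

```python
# `chat_channel:read` is needed to list; `chat_channel:write` to create/manage channels.
REQUIRED_SCOPES = {
    "list": "chat_channel:read",
    "create": "chat_channel:write",
}


def diagnose(operation, granted_scope):
    """Hypothetical helper: suggest a likely cause for a failed channel call."""
    required = REQUIRED_SCOPES[operation]
    # OAuth 2.0 scope strings are space-delimited.
    granted = set(granted_scope.split())
    if required not in granted:
        return f"missing scope: {required}"
    if operation == "create":
        # The scope is present, so account policy is the next thing to check.
        return "scope present: check admin policy for channel creation"
    return "unclassified failure: inspect the response body"


print(diagnose("list", "chat_message:read"))  # missing scope: chat_channel:read
```

The result is only a hint: a failed call can also mean a malformed request, so log the response body alongside it.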

