# Chatbot Setup - Complete Working Example

Build your first interactive Zoom chatbot from scratch. This guide provides complete, production-ready code.

## Prerequisites

- Completed [Environment Setup](../concepts/environment-setup.md)
- Obtained Bot JID, Client ID, Client Secret, Account ID, Secret Token
- Created a `.env` file with these credentials (see Step 3)

## Project Structure

```
my-zoom-chatbot/
├── .env
├── .env.example
├── package.json
├── server.js
├── routes/
│   └── webhook.js
└── utils/
    ├── auth.js
    ├── chatbot.js
    └── validation.js
```

## Step 1: Initialize Project

```bash
# Create the project folder and move into it
mkdir my-zoom-chatbot
cd my-zoom-chatbot
# Generate package.json, accepting the default answers (-y)
npm init -y
```

## Step 2: Install Dependencies

```bash
npm install express dotenv node-fetch
```

## Step 3: Create .env File

```bash
# .env
# Sent as Basic auth credentials when requesting an access token (utils/auth.js)
ZOOM_CLIENT_ID=your_client_id_here
ZOOM_CLIENT_SECRET=your_client_secret_here
# Sent as robot_jid on every outgoing message (utils/chatbot.js)
ZOOM_BOT_JID=v1abc123xyz@xmpp.zoom.us
# HMAC key for webhook signature checks and URL validation
ZOOM_VERIFICATION_TOKEN=your_webhook_secret_token
# Not read by the code in this guide, which takes accountId from the webhook payload
ZOOM_ACCOUNT_ID=your_account_id

# Port the Express server listens on
PORT=4000
```

## Step 4: Create Utility Files

### utils/auth.js

```javascript
// utils/auth.js
const fetch = require('node-fetch');

/**
 * Get chatbot access token using client_credentials flow.
 * Reads ZOOM_CLIENT_ID and ZOOM_CLIENT_SECRET from the environment.
 *
 * @returns {Promise<string>} The `access_token` field of the token response
 * @throws {Error} "Token error: ..." when the token endpoint returns a non-OK status
 */
async function getChatbotToken() {
  const credentials = Buffer.from(
    `${process.env.ZOOM_CLIENT_ID}:${process.env.ZOOM_CLIENT_SECRET}`
  ).toString('base64');

  const response = await fetch('https://zoom.us/oauth/token', {
    method: 'POST',
    headers: {
      'Authorization': `Basic ${credentials}`,
      'Content-Type': 'application/x-www-form-urlencoded',
    },
    body: 'grant_type=client_credentials'
  });

  if (!response.ok) {
    // Read as text first so a non-JSON error page does not hide the real failure
    const rawBody = await response.text();
    let detail = `HTTP ${response.status}`;
    try {
      const error = JSON.parse(rawBody);
      detail = error.error_description || error.error || detail;
    } catch (parseError) {
      // Body is not usable JSON: report the status along with the raw text
      detail = `${detail} ${rawBody}`.trim();
    }
    throw new Error(`Token error: ${detail}`);
  }

  const data = await response.json();
  return data.access_token;
}

// Public API of utils/auth.js
exports.getChatbotToken = getChatbotToken;
```

### utils/validation.js

```javascript
// utils/validation.js
const crypto = require('crypto');

/**
 * Verify Zoom webhook signature.
 * Recomputes the HMAC-SHA256 of `v0:{timestamp}:{body}` with
 * ZOOM_VERIFICATION_TOKEN and compares it to the x-zm-signature header.
 *
 * @param {object} req - Request with `headers` and a parsed `body`
 * @returns {boolean} true when the signature matches
 * @throws {Error} When the headers are missing or the signature does not match
 */
function verifyZoomWebhookSignature(req) {
  const signature = req.headers['x-zm-signature'];
  const timestamp = req.headers['x-zm-request-timestamp'];

  if (!signature || !timestamp) {
    throw new Error('Missing signature headers');
  }

  const message = `v0:${timestamp}:${JSON.stringify(req.body)}`;
  const hash = crypto
    .createHmac('sha256', process.env.ZOOM_VERIFICATION_TOKEN)
    .update(message)
    .digest('hex');

  const expected = Buffer.from(`v0=${hash}`);
  const received = Buffer.from(signature);

  // Constant-time comparison avoids leaking the expected signature through timing.
  // timingSafeEqual throws on buffers of different length, so check that first.
  if (received.length !== expected.length || !crypto.timingSafeEqual(received, expected)) {
    throw new Error('Invalid webhook signature');
  }

  return true;
}

/**
 * Sanitize message (4096 char limit)
 */
function sanitizeMessage(message) {
  if (typeof message !== 'string') return '';
  return message
    .trim()
    .replace(/[\x00-\x1F\x7F]/g, '')
    .substring(0, 4096);
}

/**
 * Check that a value looks like a JID: two non-empty parts joined by a
 * single "@", with no whitespace.
 *
 * @param {*} jid - Value to check
 * @returns {boolean} true when the value is a string in that format
 */
function isValidJID(jid) {
  const jidPattern = /^[^@\s]+@[^@\s]+$/;
  const isNonBlankString = typeof jid === 'string' && jid.trim() !== '';

  return isNonBlankString && jidPattern.test(jid);
}

// Public API of utils/validation.js
exports.verifyZoomWebhookSignature = verifyZoomWebhookSignature;
exports.sanitizeMessage = sanitizeMessage;
exports.isValidJID = isValidJID;
```

### utils/chatbot.js

```javascript
// utils/chatbot.js
const fetch = require('node-fetch');
const { getChatbotToken } = require('./auth');
const { sanitizeMessage } = require('./validation');

/**
 * Send chatbot message
 */
async function sendChatbotMessage(toJid, accountId, content) {
  const accessToken = await getChatbotToken();

  const body = {
    robot_jid: process.env.ZOOM_BOT_JID,
    to_jid: toJid,
    account_id: accountId,
    content: content
  };

  const response = await fetch('https://api.zoom.us/v2/im/chat/messages', {
    method: 'POST',
    headers: {
      'Authorization': `Bearer ${accessToken}`,
      'Content-Type': 'application/json',
    },
    body: JSON.stringify(body),
  });

  if (!response.ok) {
    const error = await response.json();
    throw new Error(`Send message error: ${JSON.stringify(error)}`);
  }

  return response.json();
}

/**
 * Send a single sanitized text message.
 *
 * @param {string} toJid - Recipient JID
 * @param {string} accountId - Account ID forwarded to sendChatbotMessage
 * @param {string} text - Text passed through sanitizeMessage before sending
 * @returns {Promise<object>} Result of sendChatbotMessage
 */
async function sendTextMessage(toJid, accountId, text) {
  const messageBlock = { type: 'message', text: sanitizeMessage(text) };
  const content = { body: [messageBlock] };

  return sendChatbotMessage(toJid, accountId, content);
}

/**
 * Send a titled message followed by a row of action buttons.
 *
 * @param {string} toJid - Recipient JID
 * @param {string} accountId - Account ID forwarded to sendChatbotMessage
 * @param {object} options - `title`, `message` (sanitized before sending) and
 *   `buttons` (each with `text`, `value` and optional `style`)
 * @returns {Promise<object>} Result of sendChatbotMessage
 */
async function sendMessageWithButtons(toJid, accountId, options) {
  const { title, message, buttons } = options;

  const messageBlock = { type: 'message', text: sanitizeMessage(message) };

  // Buttons without a style fall back to 'Default'
  const toActionItem = ({ text, value, style }) => ({ text, value, style: style || 'Default' });
  const actionsBlock = { type: 'actions', items: buttons.map(toActionItem) };

  const content = {
    head: { text: title },
    body: [messageBlock, actionsBlock]
  };

  return sendChatbotMessage(toJid, accountId, content);
}

/**
 * Send a titled message made of key/value fields.
 *
 * @param {string} toJid - Recipient JID
 * @param {string} accountId - Account ID forwarded to sendChatbotMessage
 * @param {object} options - `title` and `fields` (each with `key` and `value`)
 * @returns {Promise<object>} Result of sendChatbotMessage
 */
async function sendMessageWithFields(toJid, accountId, options) {
  const { title, fields } = options;

  // Only `key` and `value` are forwarded; other properties are dropped
  const items = fields.map(({ key, value }) => ({ key, value }));

  const content = {
    head: { text: title },
    body: [{ type: 'fields', items }]
  };

  return sendChatbotMessage(toJid, accountId, content);
}

// Public API of utils/chatbot.js
exports.sendChatbotMessage = sendChatbotMessage;
exports.sendTextMessage = sendTextMessage;
exports.sendMessageWithButtons = sendMessageWithButtons;
exports.sendMessageWithFields = sendMessageWithFields;
```

## Step 5: Create Webhook Handler

### routes/webhook.js

```javascript
// routes/webhook.js
const crypto = require('crypto');
const { verifyZoomWebhookSignature } = require('../utils/validation');
const { sendTextMessage, sendMessageWithButtons } = require('../utils/chatbot');

async function handleWebhook(req, res) {
  try {
    // Verify signature
    verifyZoomWebhookSignature(req);

    const { event, payload } = req.body;

    switch (event) {
      case 'endpoint.url_validation':
        return handleUrlValidation(req, res);

      case 'bot_installed':
        console.log('Bot installed for account:', payload.accountId);
        return res.status(200).json({ success: true });

      case 'bot_notification':
        return handleBotNotification(payload, res);

      case 'interactive_message_actions':
        return handleButtonClick(payload, res);

      case 'app_deauthorized':
        console.log('Bot uninstalled for account:', payload.accountId);
        return res.status(200).json({ success: true });

      default:
        console.log('Unsupported event:', event);
        return res.status(200).json({ success: true });
    }
  } catch (error) {
    console.error('Webhook error:', error);
    
    if (error.message.includes('signature')) {
      return res.status(401).json({ error: 'Invalid webhook signature' });
    }
    
    return res.status(500).json({ error: error.message });
  }
}

/**
 * Answer the URL validation challenge by echoing `plainToken` together with
 * its hex HMAC-SHA256, keyed with ZOOM_VERIFICATION_TOKEN.
 *
 * @param {object} req - Request with `body.payload.plainToken`
 * @param {object} res - Response that receives the 200 JSON reply
 */
function handleUrlValidation(req, res) {
  const challenge = req.body.payload.plainToken;

  const hmac = crypto.createHmac('sha256', process.env.ZOOM_VERIFICATION_TOKEN);
  hmac.update(challenge);

  const reply = { plainToken: challenge, encryptedToken: hmac.digest('hex') };
  return res.status(200).json(reply);
}

/**
 * Handle bot notification (slash command or direct message)
 */
async function handleBotNotification(payload, res) {
  const { toJid, cmd, accountId, userName } = payload;

  console.log(`${userName} sent: ${cmd}`);

  // Respond immediately
  res.status(200).json({ success: true });

  // Process command asynchronously
  try {
    // Simple command router
    if (cmd.toLowerCase().includes('help')) {
      await sendTextMessage(toJid, accountId, 
        'Available commands:\n- help: Show this message\n- ping: Test bot\n- demo: Show demo buttons'
      );
    } 
    else if (cmd.toLowerCase().includes('ping')) {
      await sendTextMessage(toJid, accountId, 'Pong! 🏓');
    } 
    else if (cmd.toLowerCase().includes('demo')) {
      await sendMessageWithButtons(toJid, accountId, {
        title: 'Demo Buttons',
        message: 'Click a button below:',
        buttons: [
          { text: 'Option A', value: 'option_a', style: 'Primary' },
          { text: 'Option B', value: 'option_b', style: 'Default' },
          { text: 'Cancel', value: 'cancel', style: 'Danger' }
        ]
      });
    } 
    else {
      await sendTextMessage(toJid, accountId, 
        `You said: "${cmd}"\n\nType "help" to see available commands.`
      );
    }
  } catch (error) {
    console.error('Error processing command:', error);
  }
}

/**
 * Acknowledge a button click, then send the reply for the clicked value.
 * Errors while replying are logged, not rethrown.
 *
 * @param {object} payload - Provides `actionItem`, `toJid`, `accountId` and `userName`
 * @param {object} res - Response used for the acknowledgement
 */
async function handleButtonClick(payload, res) {
  const { actionItem, toJid, accountId, userName } = payload;
  const selected = actionItem.value;

  console.log(`${userName} clicked: ${selected}`);

  // Acknowledge before sending the chat reply
  res.status(200).json({ success: true });

  const replies = new Map([
    ['option_a', '✅ You selected Option A'],
    ['option_b', '✅ You selected Option B'],
    ['cancel', '❌ Cancelled']
  ]);

  try {
    const reply = replies.has(selected) ? replies.get(selected) : `Unknown action: ${selected}`;
    await sendTextMessage(toJid, accountId, reply);
  } catch (error) {
    console.error('Error processing button click:', error);
  }
}

// Only the entry point is exported; the event handlers stay private to this module
exports.handleWebhook = handleWebhook;
```

## Step 6: Create Main Server

### server.js

```javascript
// server.js
require('dotenv').config();
const express = require('express');
const { handleWebhook } = require('./routes/webhook');

const PORT = process.env.PORT || 4000;
const app = express();

/**
 * Reply to GET / with a status message
 */
function handleStatus(req, res) {
  res.json({ message: 'Zoom Team Chat Bot is running!' });
}

/**
 * Log the port and webhook URL once the server is listening
 */
function logStartup() {
  const publicBaseUrl = process.env.PUBLIC_BASE_URL || 'https://YOUR_PUBLIC_BASE_URL';

  console.log(`Server running on port ${PORT}`);
  console.log(`Webhook endpoint: ${publicBaseUrl}/webhook`);
}

// Body parsers are registered before the routes that read req.body
app.use(express.json(), express.urlencoded({ extended: true }));

app.get('/', handleStatus);
app.post('/webhook', handleWebhook);

app.listen(PORT, logStartup);
```

## Step 7: Test Locally with ngrok

```bash
# Install ngrok globally
npm install -g ngrok

# Start your server and leave it running
node server.js

# In a new terminal, expose the server with ngrok (the port must match PORT in .env)
ngrok http 4000

# Copy the HTTPS URL (e.g., https://abc123.ngrok.io) for use in Step 8
```

## Step 8: Configure Zoom Marketplace

1. Go to your app in [Zoom Marketplace](https://marketplace.zoom.us/)
2. Navigate to **Features** → **Team Chat Subscription**
3. Set **Bot Endpoint URL**: `https://abc123.ngrok.io/webhook` (replace the host with your own ngrok URL from Step 7)
4. Set **Slash Command**: `/mybot`
5. Click **Save**

Zoom will send an `endpoint.url_validation` request. If validation succeeds, you'll see a green checkmark.

## Step 9: Install and Test

1. Go to **Local Test** page in Zoom Marketplace
2. Click **Add App Now**
3. Click **Allow**
4. Open Zoom Team Chat
5. In any channel, type: `/mybot help`

You should see the bot respond with the help message!

## Testing Checklist

- [ ] `/mybot help` - Shows help message
- [ ] `/mybot ping` - Responds with "Pong! 🏓"
- [ ] `/mybot demo` - Shows buttons
- [ ] Click button - Sends confirmation message

## Production Deployment

### Environment Variables

```bash
# Production .env (same keys as Step 3, plus NODE_ENV)
ZOOM_CLIENT_ID=your_production_client_id
ZOOM_CLIENT_SECRET=your_production_client_secret
ZOOM_BOT_JID=v1abc123xyz@xmpp.zoom.us  # Production Bot JID
# HMAC key for webhook signature checks and URL validation
ZOOM_VERIFICATION_TOKEN=your_production_token
ZOOM_ACCOUNT_ID=your_account_id

PORT=4000
NODE_ENV=production
```

### Deploy to Cloud

**Options**:
- Heroku
- AWS Lambda
- Google Cloud Run
- Digital Ocean App Platform
- Vercel (with serverless functions)

**Requirements**:
- HTTPS endpoint (required for production)
- Publicly accessible URL
- Update Bot Endpoint URL in Zoom Marketplace to production URL

## Next Steps

- [Button Actions](button-actions.md) - Advanced button handling
- [LLM Integration](llm-integration.md) - Add Claude/GPT
- [Message Cards Reference](../references/message-cards.md) - Rich message components
- [Webhook Events Reference](../references/webhook-events.md) - All webhook events

## Troubleshooting

| Issue | Solution |
|-------|----------|
| "Invalid signature" | Verify ZOOM_VERIFICATION_TOKEN matches Zoom Marketplace |
| Bot doesn't respond | Check ngrok is running and URL is correct |
| URL validation fails | Ensure endpoint returns plainToken + encryptedToken |
| Messages not sending | Verify Bot JID and Account ID are correct |

## Resources

- [Chatbot Quickstart (Official)](https://github.com/zoom/chatbot-nodejs-quickstart)
- [Claude Chatbot Sample](https://github.com/zoom/zoom-chatbot-claude-sample)
- [Unsplash Chatbot Sample](https://github.com/zoom/unsplash-chatbot)
