# Database Integration (Stateful Bots)

Persist state in a database when your bot needs to support:

- multi-step workflows
- approvals
- linking Zoom users to internal system users
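
Workflows and approvals need stored state because the request and the decision arrive as separate events. Here is a minimal sketch of an approval, assuming SQLite and the `workflows` columns listed under Suggested Tables. The status values, function names, and sample IDs are hypothetical and are not part of any Zoom API.

```python
import json
import sqlite3

# Assumed status values (hypothetical, pick your own).
PENDING, APPROVED, REJECTED = "pending", "approved", "rejected"


def start_approval(conn: sqlite3.Connection, workflow_id: str, payload: dict) -> None:
    """Hypothetical helper: store a new request in the pending state."""
    with conn:  # commits on success, rolls back on error
        conn.execute(
            "INSERT INTO workflows (workflow_id, status, payload_json) VALUES (?, ?, ?)",
            (workflow_id, PENDING, json.dumps(payload)),
        )


def resolve_approval(conn: sqlite3.Connection, workflow_id: str, decision: str) -> bool:
    """Hypothetical helper: apply a decision only if the request is still pending."""
    if decision not in (APPROVED, REJECTED):
        raise ValueError(f"unknown decision: {decision}")
    with conn:
        cur = conn.execute(
            "UPDATE workflows SET status = ? WHERE workflow_id = ? AND status = ?",
            (decision, workflow_id, PENDING),
        )
    # Zero rows changed means the ID is unknown or the request was already resolved.
    return cur.rowcount == 1


# In-memory database for the demo only; a real bot needs durable storage.
conn = sqlite3.connect(":memory:")
conn.execute(
    "CREATE TABLE workflows ("
    "workflow_id TEXT PRIMARY KEY, status TEXT NOT NULL, payload_json TEXT NOT NULL)"
)

start_approval(conn, "wf-1", {"request": "example"})  # hypothetical ID and payload
first = resolve_approval(conn, "wf-1", APPROVED)   # True: pending -> approved
second = resolve_approval(conn, "wf-1", REJECTED)  # False: already resolved
```

Checking the current status inside the `UPDATE` means the first decision wins, so a repeated click or duplicate event cannot overwrite it.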

## Suggested Tables

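- `installations` (`account_id`, `bot_jid`, `created_at`): accounts where the bot is installed
- `users` (`zoom_jid`, `internal_user_id`): mapping from Zoom users to internal system users
- `workflows` (`workflow_id`, `status`, `payload_json`): current status and data for each workflow or approval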
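
One way to create these tables is sketched here, assuming SQLite 3.24 or later (for `ON CONFLICT ... DO UPDATE`). The column types, primary keys (one installation per account, one internal user per JID), helper names, and sample values are assumptions, so adjust them to your data model.

```python
import sqlite3
from typing import Optional

# Column names follow the list of tables; types and keys are assumptions.
SCHEMA = """
CREATE TABLE IF NOT EXISTS installations (
    account_id TEXT PRIMARY KEY,
    bot_jid    TEXT NOT NULL,
    created_at TEXT NOT NULL DEFAULT CURRENT_TIMESTAMP
);
CREATE TABLE IF NOT EXISTS users (
    zoom_jid         TEXT PRIMARY KEY,
    internal_user_id TEXT NOT NULL
);
CREATE TABLE IF NOT EXISTS workflows (
    workflow_id  TEXT PRIMARY KEY,
    status       TEXT NOT NULL,
    payload_json TEXT NOT NULL
);
"""


def save_installation(db: sqlite3.Connection, account_id: str, bot_jid: str) -> None:
    """Hypothetical helper: insert, or refresh bot_jid while keeping created_at."""
    with db:
        db.execute(
            "INSERT INTO installations (account_id, bot_jid) VALUES (?, ?) "
            "ON CONFLICT(account_id) DO UPDATE SET bot_jid = excluded.bot_jid",
            (account_id, bot_jid),
        )


def link_user(db: sqlite3.Connection, zoom_jid: str, internal_user_id: str) -> None:
    """Hypothetical helper: create or replace the link for a Zoom user."""
    with db:
        db.execute(
            "INSERT INTO users (zoom_jid, internal_user_id) VALUES (?, ?) "
            "ON CONFLICT(zoom_jid) DO UPDATE "
            "SET internal_user_id = excluded.internal_user_id",
            (zoom_jid, internal_user_id),
        )


def find_internal_user(db: sqlite3.Connection, zoom_jid: str) -> Optional[str]:
    """Hypothetical helper: return the linked ID, or None if the user is not linked."""
    row = db.execute(
        "SELECT internal_user_id FROM users WHERE zoom_jid = ?", (zoom_jid,)
    ).fetchone()
    return row[0] if row else None


db = sqlite3.connect(":memory:")  # demo only; use durable storage in a real bot
db.executescript(SCHEMA)

# Placeholder values, not real Zoom identifiers.
save_installation(db, "account-1", "bot-jid-1")
link_user(db, "user-jid-1", "emp-42")
linked = find_internal_user(db, "user-jid-1")    # "emp-42"
unlinked = find_internal_user(db, "user-jid-2")  # None
```

Upserts make both writes safe to repeat, so a reinstall or relink updates the existing row instead of failing on the primary key.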

