# Dropdown Selects (Chatbot API)

Use a dropdown in a chatbot message card when the user needs to select:

- a channel
- a user
- an option from a fixed list
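
A minimal sketch of building a card for each of these three cases. The helper `build_select_card` is hypothetical.

```python
def build_select_card(
    title: str,
    *,
    options: list[tuple[str, str]],
) -> dict:
    """Hypothetical helper: build card content holding one dropdown."""
    select = {"type": "dropdown"}
    # Each option has a display label and a stable value for the handler.
    select["select_items"] = [
        {"text": label, "value": value} for label, value in options
    ]

    return {"head": {"text": title}, "body": [select]}


# Illustrative cards for the three use cases.
channel_card = build_select_card(
    "Post update",
    options=[("General", "general"), ("Engineering", "engineering")],
)
user_card = build_select_card(
    "Assign task",
    options=[("Alice", "alice"), ("Bob", "bob")],
)
priority_card = build_select_card(
    "Set priority",
    options=[("High", "high"), ("Medium", "medium"), ("Low", "low")],
)
```

Keeping the display label separate from the value lets you reword an option without changing the code that handles it.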

## Pattern

1. Send a card that contains a select (dropdown) element.
2. The user selects an option and submits it (or triggers an action).
3. Handle the selection in your webhook handler and update your app's state.

