# Form Submissions (Chatbot API)

Forms inside cards collect user input; each submission reaches your app as a webhook.

## Pattern

1. Send a card with form fields.
2. Receive the `chat_message.submit` webhook when the user submits the form.
3. Validate the inputs, then respond with an updated card or a confirmation message.

## Pitfalls

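- Always validate types (dates, numbers) server-side; don't assume the form enforced them.
- Treat submitted text as untrusted input: validate it on arrival and escape it before rendering it anywhere.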
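
A minimal sketch of both pitfalls. The field names (`start_date`, `days`, `note`), the limits, and the function names are hypothetical, and the HTML escaping assumes the text is later shown on an HTML page.

```python
import html
import re
from datetime import datetime
from typing import Any, Dict, Tuple

MAX_DAYS = 30        # hypothetical limit
MAX_NOTE_LEN = 500   # hypothetical limit


def validate(values: Dict[str, Any]) -> Tuple[Dict[str, Any], Dict[str, str]]:
    """Return (parsed values, error messages), both keyed by field name."""
    clean: Dict[str, Any] = {}
    errors: Dict[str, str] = {}

    # Date: parsing rejects impossible dates (ValueError) and
    # missing or non-string values (TypeError).
    try:
        parsed = datetime.strptime(values.get("start_date"), "%Y-%m-%d")
        clean["start_date"] = parsed.date()
    except (TypeError, ValueError):
        errors["start_date"] = "Enter a date as YYYY-MM-DD."

    # Number: accept 1 to 3 ASCII digits only, then check the range.
    days = values.get("days")
    if (isinstance(days, str) and re.fullmatch(r"[0-9]{1,3}", days)
            and 1 <= int(days) <= MAX_DAYS):
        clean["days"] = int(days)
    else:
        errors["days"] = f"Enter a whole number from 1 to {MAX_DAYS}."

    # Free text (optional): cap the length, drop non-printable characters
    # except newlines, and trim surrounding whitespace.
    note = values.get("note", "")
    if isinstance(note, str) and len(note) <= MAX_NOTE_LEN:
        kept = (ch for ch in note if ch.isprintable() or ch == "\n")
        clean["note"] = "".join(kept).strip()
    else:
        errors["note"] = f"Enter text of at most {MAX_NOTE_LEN} characters."

    return clean, errors


def render_note_html(note: str) -> str:
    """Escape at output time so submitted markup is shown as literal text."""
    return f"<p>{html.escape(note)}</p>"
```

Collecting errors per field lets one updated card report every problem at once. Escaping belongs at the point of output because the right escaping depends on the destination.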

