# LLM Integration

Use an LLM to interpret the intent of a user's Team Chat message, then call Zoom APIs or respond with a rich message card.

Recommended flow:

1. Receive the `bot_notification` event.
2. Extract the user's text and the channel context from the event.
3. Classify the intent with your LLM (meeting actions, help, status).
4. Execute the safe backend action that matches the intent (for example, create or list meetings).
5. Send a structured response back to Team Chat.
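
The flow above can be sketched as a single handler. This is a minimal sketch, not a definitive implementation: the `bot_notification` event name comes from the steps above. The payload fields (`cmd`, `toJid`, `accountId`, `robotJid`) and the reply shape (`robot_jid`, `to_jid`, `account_id`, `content`) follow the Team Chat webhook and troubleshooting pages. The intent names, the `llm` callable, the stub actions, and the helper functions are hypothetical. Webhook verification and the HTTP call that posts the reply are left out.

```python
import json
from typing import Callable, Dict, Optional

# Hypothetical stub actions; real ones would call Zoom APIs.
# The keys double as the allowlist of intents the bot may act on.
ACTIONS: Dict[str, Callable[[dict], str]] = {
    "list_meetings": lambda ctx: "Stub: list the user's meetings here.",
    "create_meeting": lambda ctx: "Stub: create a meeting here.",
    "status": lambda ctx: "Stub: report bot status here.",
    "help": lambda ctx: "Try asking me to list or create meetings.",
}

# Hypothetical prompt asking the model for a JSON intent label.
PROMPT = (
    "Classify the message into one intent from: "
    + ", ".join(sorted(ACTIONS))
    + '. Reply only with JSON such as {"intent": "help"}.\nMessage: '
)


def classify_intent(text: str, llm: Callable[[str], str]) -> str:
    """Return an allowlisted intent, falling back to "help"."""
    raw = llm(PROMPT + text)
    try:
        intent = json.loads(raw).get("intent")
    except (json.JSONDecodeError, AttributeError):
        return "help"  # Reply was not JSON, or not a JSON object.
    if isinstance(intent, str) and intent in ACTIONS:
        return intent
    return "help"  # Unknown labels never reach a backend action.


def handle_event(event: dict, llm: Callable[[str], str]) -> Optional[dict]:
    """Turn an incoming event into a reply body, or None if ignored."""
    # Step 1: act only on bot_notification events.
    if event.get("event") != "bot_notification":
        return None

    # Step 2: extract the text; the payload also carries channel context.
    payload = event.get("payload", {})
    text = payload.get("cmd", "").strip()

    # Step 3: classify; empty messages skip the model call.
    intent = classify_intent(text, llm) if text else "help"

    # Step 4: run the matching allowlisted action.
    result = ACTIONS[intent](payload)

    # Step 5: build the structured reply.
    return {
        "robot_jid": payload.get("robotJid"),
        "to_jid": payload.get("toJid"),
        "account_id": payload.get("accountId"),
        "content": {
            "head": {"text": intent},
            "body": [{"type": "message", "text": result}],
        },
    }


if __name__ == "__main__":
    # Hypothetical event and a fake model standing in for a real LLM client.
    sample = {
        "event": "bot_notification",
        "payload": {"cmd": "what meetings do I have?", "toJid": "channel-1"},
    }
    reply = handle_event(sample, lambda prompt: '{"intent": "list_meetings"}')
    print(json.dumps(reply, indent=2))
```

In this sketch the model only picks a label, and the code decides what runs. A malformed or unexpected model reply falls back to `help` instead of triggering an action, which is one way to keep step 4 safe.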

Implementation references:

- [Chatbot Setup](chatbot-setup.md)
- [Sample Repositories](../references/samples.md)
