# Multi-Step Workflows (Chatbot API)

## Pattern

1. Send a card with buttons (step 1).
2. When the user clicks a button, update the stored workflow state and respond with the step 2 card.
3. Repeat for each remaining step until the workflow is complete.
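
One way to model this pattern is as a small state machine keyed by a workflow ID. The following is a minimal sketch under stated assumptions: the step definitions, the card dictionary shape, the `step:choice` button value format, the in-memory store, and the function names (`start`, `on_click`, `render_card`) are all hypothetical and are not the Chatbot API's message schema.

```python
from dataclasses import dataclass, field

# Hypothetical workflow definition: one entry per card.
STEPS = [
    {"key": "environment", "prompt": "Pick an environment",
     "buttons": ["staging", "production"]},
    {"key": "confirm", "prompt": "Deploy now?", "buttons": ["yes", "no"]},
]


@dataclass
class WorkflowState:
    step: int = 0  # index into STEPS of the card awaiting a click
    answers: dict = field(default_factory=dict)


# Assumption: an in-memory dict stands in for a durable store.
states = {}


def render_card(step):
    """Build a placeholder card (not the real message schema) for a step."""
    spec = STEPS[step]
    # Embed the step index in each value so clicks on old cards are detectable.
    buttons = [{"label": b, "value": f"{step}:{b}"} for b in spec["buttons"]]
    return {"text": spec["prompt"], "buttons": buttons}


def start(workflow_id):
    """Create fresh state and return the step 1 card."""
    states[workflow_id] = WorkflowState()
    return render_card(0)


def on_click(workflow_id, value):
    """Record the clicked choice and return the next card to send."""
    state = states.get(workflow_id)
    if state is None:
        return {"text": "This workflow is no longer active.", "buttons": []}

    step_text, choice = value.split(":", 1)
    if int(step_text) != state.step:
        # Click came from a different card: re-send the current one unchanged.
        return render_card(state.step)

    state.answers[STEPS[state.step]["key"]] = choice
    state.step += 1
    if state.step < len(STEPS):
        return render_card(state.step)

    # Last step answered: discard the state and summarize the answers.
    del states[workflow_id]
    summary = ", ".join(f"{k}={v}" for k, v in state.answers.items())
    return {"text": f"Done: {summary}", "buttons": []}
```

Carrying the step index in the button value means a click on an earlier card cannot be recorded as the answer to a later one. An in-memory store loses progress on restart and is not shared across instances, so a real deployment would likely keep this state in a database or cache.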

## Pitfalls

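- Webhooks can be delivered more than once; deduplicate by event ID when one is available so that a repeated delivery does not advance the workflow twice.
- Avoid writing personally identifiable information (PII) to logs.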
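
Both pitfalls can be handled at the webhook entry point. This is a rough sketch that takes the parsed payload as a dict; the caller passes in the event ID (or `None` if there is none) and the field names that are safe to log. The 10-minute retention window and the `Deduper` and `handle_webhook` helpers are this example's own, so check the actual payload for a usable identifier.

```python
import logging
import time

logger = logging.getLogger("chatbot")


def safe_fields(event, allowed):
    """Keep only allowlisted fields so names and message text stay out of logs."""
    return {k: event[k] for k in allowed if k in event}


class Deduper:
    """Remembers recently seen event IDs in memory for a limited time."""

    def __init__(self, ttl_seconds=600, clock=time.monotonic):
        self.ttl_seconds = ttl_seconds  # this example's window, not a documented value
        self.clock = clock
        self.seen = {}  # event ID -> time first seen

    def first_seen(self, event_id):
        """Return True and record the ID unless it was seen within the window."""
        now = self.clock()
        # Drop expired entries so memory does not grow without bound.
        self.seen = {k: t for k, t in self.seen.items()
                     if now - t < self.ttl_seconds}
        if event_id in self.seen:
            return False
        self.seen[event_id] = now
        return True

    def forget(self, event_id):
        """Remove an ID so a later redelivery is processed again."""
        self.seen.pop(event_id, None)


def handle_webhook(event, event_id, deduper, process, log_fields=()):
    """Call process(event) unless it is a duplicate; return True if it ran."""
    # Only the fields named in log_fields are ever written to logs.
    if event_id is not None and not deduper.first_seen(event_id):
        logger.info("duplicate skipped: %s", safe_fields(event, log_fields))
        return False

    logger.info("processing: %s", safe_fields(event, log_fields))
    try:
        process(event)
    except Exception:
        # Processing failed: unmark the ID so a redelivery is not skipped.
        deduper.forget(event_id)
        raise
    return True
```

An allowlist tends to be safer than a blocklist for logging because new payload fields are excluded by default. Events without an ID pass straight through here, so the handler itself should still tolerate repeats.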

