# OAuth Setup (Team Chat API)

This guide covers user OAuth for the **Team Chat API**, where calls act on behalf of a signed-in Zoom user (user-level actions).

## What You Need

- App type: **General App (OAuth)**
- Redirect URL: your app's callback URL, matching the value configured for the app in the Marketplace
- Scopes (typical):
  - `chat_message:write`
  - `chat_channel:read`

## Flow Summary

1. Redirect the user to the Zoom authorize URL.
2. Receive the authorization `code` at your redirect URL.
3. Exchange the `code` for an `access_token` and a `refresh_token`.
4. Store the tokens per user.
5. Use the `refresh_token` to get a new access token when the current one expires.
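
Steps 4 and 5 can be sketched as follows. This is a minimal sketch, assuming Node 18+ (global `fetch`) and a token response that follows standard OAuth 2.0 (`access_token`, `refresh_token`, and `expires_in` in seconds). The names `tokenStore`, `saveTokens`, and `getAccessToken`, the 60-second margin, and the `fetchImpl` parameter are hypothetical.

```js
// Hypothetical in-memory store keyed by user ID; use a session store or DB in production.
const tokenStore = new Map();

// Assumed safety margin: refresh slightly before the token actually expires.
const EXPIRY_MARGIN_MS = 60_000;

// Hypothetical helper. Assumes `expires_in` is a lifetime in seconds (standard OAuth 2.0).
function saveTokens(userId, response) {
  const previous = tokenStore.get(userId);
  tokenStore.set(userId, {
    accessToken: response.access_token,
    // Prefer a newly issued refresh token; keep the old one only if none came back.
    refreshToken: response.refresh_token ?? previous?.refreshToken,
    expiresAt: Date.now() + response.expires_in * 1000,
  });
}

// Hypothetical helper: returns a usable access token, refreshing it first if needed.
async function getAccessToken(userId, { clientId, clientSecret }, fetchImpl = fetch) {
  const saved = tokenStore.get(userId);
  if (!saved) throw new Error(`No tokens stored for user ${userId}`);
  if (Date.now() < saved.expiresAt - EXPIRY_MARGIN_MS) return saved.accessToken;

  const basic = Buffer.from(`${clientId}:${clientSecret}`).toString("base64");
  const res = await fetchImpl("https://zoom.us/oauth/token", {
    method: "POST",
    headers: { Authorization: `Basic ${basic}` },
    // fetch sends URLSearchParams as application/x-www-form-urlencoded.
    body: new URLSearchParams({
      grant_type: "refresh_token",
      refresh_token: saved.refreshToken,
    }),
  });
  if (!res.ok) throw new Error(`Token refresh failed with status ${res.status}`);

  saveTokens(userId, await res.json());
  return tokenStore.get(userId).accessToken;
}
```

Storing an absolute `expiresAt` turns the expiry check into a single comparison, and saving the whole refresh response keeps the store correct if the server rotates refresh tokens.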

## In-App Web Flow Pattern (Recommended)

For browser demos, keep the whole flow inside your app so that no one has to copy and paste codes or tokens by hand:

1. The user clicks **Connect Zoom User** in your UI.
2. The backend generates a random `state` value and returns the authorize URL (`https://zoom.us/oauth/authorize`) with that `state` attached.
3. The app redirects the browser to the Zoom consent screen.
4. The callback route checks that the returned `state` matches the one it issued, then exchanges the `code` at `https://zoom.us/oauth/token`.
5. The callback page stores the token (`localStorage` for demos only; a server session or database in production) and redirects back to the app.
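
The `state` handling in steps 2 and 4 might look like the sketch below. It assumes the standard OAuth 2.0 query parameters (`response_type`, `client_id`, `redirect_uri`, `state`) and a `sessionId` that your app already tracks per browser. `pendingStates`, `createAuthorizeUrl`, and `readCallbackCode` are hypothetical names.

```js
const { randomBytes } = require("node:crypto");

// Hypothetical in-memory map of session ID -> issued state; use your session store in production.
const pendingStates = new Map();

// Hypothetical helper for step 2: issue a random state and build the authorize URL.
function createAuthorizeUrl(sessionId, { clientId, redirectUri }) {
  const state = randomBytes(16).toString("hex");
  pendingStates.set(sessionId, state);

  const url = new URL("https://zoom.us/oauth/authorize");
  // Assumed: standard OAuth 2.0 authorization request parameters.
  url.search = new URLSearchParams({
    response_type: "code",
    client_id: clientId,
    redirect_uri: redirectUri,
    state,
  }).toString();
  return url.toString();
}

// Hypothetical helper for step 4: validate state and return the code to exchange.
// `callbackUrl` must be an absolute URL.
function readCallbackCode(sessionId, callbackUrl) {
  const params = new URL(callbackUrl).searchParams;
  const expected = pendingStates.get(sessionId);
  pendingStates.delete(sessionId); // Each state is usable only once.

  if (!expected || params.get("state") !== expected) {
    throw new Error("OAuth state mismatch");
  }
  const code = params.get("code");
  if (!code) throw new Error("Callback is missing the authorization code");
  return code;
}
```

Binding `state` to the session and discarding it after one use rejects callbacks that this browser did not start (CSRF) as well as replays of an old callback URL.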

## Token Exchange (Server Side)

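A minimal sketch, assuming Node 18+ (global `fetch`); the function name `exchangeCode` and its parameter names are hypothetical:

```js
// Hypothetical helper: POSTs a form-encoded body with Authorization: Basic base64(client_id:client_secret).
async function exchangeCode(code, { clientId, clientSecret, redirectUri }) {
  const basic = Buffer.from(`${clientId}:${clientSecret}`).toString("base64");
  const body = new URLSearchParams({ grant_type: "authorization_code", code, redirect_uri: redirectUri });
  const res = await fetch("https://zoom.us/oauth/token", { method: "POST", headers: { Authorization: `Basic ${basic}` }, body });
  if (!res.ok) throw new Error(`Token exchange failed: ${res.status} ${await res.text()}`);
  return res.json(); // includes access_token and refresh_token
}
```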

## Common Errors

- `Invalid redirect`: the `redirect_uri` sent in the code exchange does not match the redirect URL in the Marketplace config.
- `Invalid access token, does not contain scopes`: the app is missing a required scope, or the user did not re-consent after the scopes changed.
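
One way to catch the scope error early is to compare the granted scopes against the ones your app needs right after the token exchange. This sketch assumes the token response carries a space-separated `scope` field, as in standard OAuth 2.0; `REQUIRED_SCOPES` and `findMissingScopes` are hypothetical names.

```js
// The typical scopes listed under "What You Need"; adjust to match your app config.
const REQUIRED_SCOPES = ["chat_message:write", "chat_channel:read"];

// Hypothetical helper. Assumes `scope` is a space-separated string of granted scopes.
function findMissingScopes(tokenResponse, required = REQUIRED_SCOPES) {
  const granted = new Set((tokenResponse.scope ?? "").split(" ").filter(Boolean));
  return required.filter((scope) => !granted.has(scope));
}

// Example with a made-up response that lacks the write scope.
console.log(findMissingScopes({ scope: "chat_channel:read" })); // [ 'chat_message:write' ]
```

If the result is not empty, check the app's scopes in the Marketplace and send the user through the consent screen again.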

## Next

- `send-message.md` to post a message once you have a user token.
- `token-management.md` for refresh strategy.
