# Scheduled Alerts (Team Chat)

## Two Common Approaches

1. Team Chat API (messages are sent as a user):
   - A cron job triggers, refreshes the user's access token, and sends a message to a channel.
2. Chatbot API (messages are sent as a bot):
   - A cron job triggers, requests a bot token, and sends a message card.
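
Both approaches can be sketched as one function per cron run. This is a minimal sketch: the function names, `cfg` keys, and `save_refresh_token` callback are hypothetical.

```python
import base64
import json
import urllib.parse
import urllib.request

TOKEN_URL = "https://zoom.us/oauth/token"
API_BASE = "https://api.zoom.us/v2"


def http_post(url, headers, body):
    """POST raw bytes and decode the JSON response."""
    request = urllib.request.Request(url, data=body, headers=headers, method="POST")
    with urllib.request.urlopen(request, timeout=10) as response:
        return json.load(response)


def request_token(cfg, params, post):
    """Hypothetical helper: call the token endpoint with HTTP Basic client auth."""
    raw = f"{cfg['client_id']}:{cfg['client_secret']}".encode()
    headers = {
        "Authorization": f"Basic {base64.b64encode(raw).decode()}",
        "Content-Type": "application/x-www-form-urlencoded",
    }
    return post(TOKEN_URL, headers, urllib.parse.urlencode(params).encode())


def send_json(token, path, payload, post):
    """Hypothetical helper: POST a JSON payload with a bearer token."""
    headers = {"Authorization": f"Bearer {token}", "Content-Type": "application/json"}
    return post(API_BASE + path, headers, json.dumps(payload).encode())


def alert_as_user(cfg, text, save_refresh_token, post=http_post):
    """Approach 1: refresh the user token, then post to a channel."""
    params = {"grant_type": "refresh_token", "refresh_token": cfg["refresh_token"]}
    tokens = request_token(cfg, params, post)
    # Persist the returned refresh token before sending.
    save_refresh_token(tokens["refresh_token"])
    payload = {"message": text, "to_channel": cfg["channel_id"]}
    return send_json(tokens["access_token"], "/chat/users/me/messages", payload, post)


def alert_as_bot(cfg, title, text, post=http_post):
    """Approach 2: request a bot token, then post a message card."""
    tokens = request_token(cfg, {"grant_type": "client_credentials"}, post)
    payload = {
        "robot_jid": cfg["robot_jid"],
        "to_jid": cfg["to_jid"],
        "account_id": cfg["account_id"],
        "content": {
            "head": {"text": title},
            "body": [{"type": "message", "text": text}],
        },
    }
    return send_json(tokens["access_token"], "/im/chat/messages", payload, post)
```

The user flow carries state between runs (the refresh token), while the bot flow requests a fresh token each time. Passing `post` as a parameter lets you exercise either flow without network access.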

## Pitfalls

- Don’t store tokens in plaintext; encrypt them at rest or keep them in a secrets manager.
- Make the cron job idempotent so that a retried or overlapping run doesn’t send duplicate messages.
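
One way to make the job idempotent is to claim a unique key per scheduled run before sending. This is a minimal sketch, assuming SQLite as the shared store; the `sent_alerts` table, the function names, and the key format are hypothetical.

```python
import sqlite3


def open_ledger(path):
    """Open the hypothetical dedupe store; the primary key rejects repeated runs."""
    conn = sqlite3.connect(path)
    conn.execute("CREATE TABLE IF NOT EXISTS sent_alerts (run_key TEXT PRIMARY KEY)")
    return conn


def send_once(conn, alert_id, scheduled_for, send):
    """Call send() at most once per (alert_id, scheduled_for) pair."""
    # Key on the scheduled time, not the current time, so retries reuse the same key.
    run_key = f"{alert_id}:{scheduled_for}"
    try:
        with conn:  # commits the claim before anything is sent
            conn.execute("INSERT INTO sent_alerts (run_key) VALUES (?)", (run_key,))
    except sqlite3.IntegrityError:
        return False  # an earlier or concurrent run already claimed this slot
    send()
    return True


if __name__ == "__main__":
    # Use a persistent file path in a real job; ":memory:" is only for this demo.
    ledger = open_ledger(":memory:")
    for _ in range(2):  # simulate cron firing twice for the same slot
        send_once(ledger, "daily-report", "09:00-day-1", lambda: print("alert sent"))
```

Claiming before sending gives at-most-once delivery: if `send()` fails, that slot is skipped on retry. Deleting the key after a failure would allow a retry, at the risk of a duplicate when the request succeeded but the response was lost.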

