# Send Your First Message (Team Chat API)

This example uses the **Team Chat API**, which sends messages as the authenticated user.

## Endpoint

`POST https://api.zoom.us/v2/chat/users/me/messages`

## Minimal Payload

```json
{
  "message": "Hello from my integration",
  "to_channel": "CHANNEL_ID"
}
```
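
The endpoint and payload above can be combined into a request as in this minimal Python sketch, which uses only the standard library. It assumes you already hold an OAuth access token for the user, that the token is sent as a `Bearer` value in the `Authorization` header, and that a successful call returns a JSON body. The helper names `build_send_request` and `send_message` are hypothetical.

```python
import json
import urllib.request

ENDPOINT = "https://api.zoom.us/v2/chat/users/me/messages"


def build_send_request(
    access_token: str, channel_id: str, message: str
) -> urllib.request.Request:
    """Hypothetical helper: build the POST request without sending it."""
    body = json.dumps({"message": message, "to_channel": channel_id})
    return urllib.request.Request(
        ENDPOINT,
        data=body.encode("utf-8"),
        method="POST",
        headers={
            # Assumption: the OAuth access token is sent as a Bearer token.
            "Authorization": f"Bearer {access_token}",
            "Content-Type": "application/json",
        },
    )


def send_message(access_token: str, channel_id: str, message: str) -> dict:
    """Hypothetical helper: send the message and return the parsed response."""
    request = build_send_request(access_token, channel_id, message)
    # urlopen raises urllib.error.HTTPError on 4xx and 5xx responses.
    with urllib.request.urlopen(request, timeout=10) as response:
        # Assumption: a successful response has a JSON body.
        return json.load(response)
```

Call it as `send_message(token, "CHANNEL_ID", "Hello from my integration")`, substituting a real channel ID. Keeping request construction separate from sending lets you inspect the URL, headers, and body without making a network call.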

## Common Pitfalls

- `to_channel` must be the ID of a channel the authenticated user can access.
- Make sure the access token has been granted the required scope:
  - `chat_message:write`
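
Both pitfalls can be checked before sending. The sketch below assumes the granted scopes are available as a space-separated string (the OAuth 2.0 `scope` format) and that you have already collected the IDs of the channels the user can access. The function `preflight_problems` and its parameters are hypothetical.

```python
REQUIRED_SCOPE = "chat_message:write"


def preflight_problems(
    granted_scope: str, channel_id: str, accessible_channel_ids: set[str]
) -> list[str]:
    """Hypothetical helper: list the reasons a send is likely to fail."""
    problems = []
    # Assumption: scopes arrive as one space-separated string.
    # Splitting first compares whole scope names rather than substrings.
    if REQUIRED_SCOPE not in granted_scope.split():
        problems.append(f"missing scope: {REQUIRED_SCOPE}")
    # Assumption: the caller fetched the user's channel IDs beforehand.
    if channel_id not in accessible_channel_ids:
        problems.append(f"channel not accessible: {channel_id}")
    return problems
```

An empty list means neither pitfall was detected. The check looks only for the scope listed above, so the API response still decides whether the send succeeds.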

