# Slash Commands (Chatbot API)

Slash commands are configured on the Marketplace app. When a user runs one, your app receives a webhook event.

## Pattern

1. Configure `/yourcommand` in the Chatbot feature settings.
2. A user runs the command in Team Chat.
3. Your webhook endpoint receives a `bot_notification` event (or equivalent) containing the command text.
4. Parse the arguments and respond with a message card.
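
Steps 3 and 4 can be sketched as a function that turns an incoming event into a reply. Only `bot_notification` and `/yourcommand` come from this page. The envelope keys (`event`, `payload`), the payload fields (`cmd`, `robotJid`, `toJid`, `accountId`), the reply fields (`robot_jid`, `to_jid`, `account_id`, `content`), and the card shape are assumptions to check against the Chatbot API reference. The sketch also assumes `cmd` holds only the text typed after `/yourcommand`. The function names and the `echo` and `help` subcommands are hypothetical.

```python
from typing import Optional


def build_card(title: str, text: str) -> dict:
    """Hypothetical helper: a card with a header and one text block (assumed shape)."""
    return {"head": {"text": title}, "body": [{"type": "message", "text": text}]}


def handle_event(event: dict) -> Optional[dict]:
    """Hypothetical handler: return a reply body, or None for other event types."""
    # Assumed envelope: {"event": ..., "payload": {...}}
    if event.get("event") != "bot_notification":
        return None

    payload = event.get("payload", {})
    # Assumption: "cmd" is the text typed after /yourcommand.
    words = payload.get("cmd", "").split()
    subcommand, args = (words[0].lower(), words[1:]) if words else ("help", [])

    # "echo" and "help" are hypothetical subcommands.
    if subcommand == "echo" and args:
        text = " ".join(args)
    elif subcommand in ("echo", "help"):
        text = "Usage: /yourcommand echo <text>"
    else:
        text = f"Unknown subcommand: {subcommand}"

    # Assumed field names: reply as the same bot, to the same chat and account.
    return {
        "robot_jid": payload.get("robotJid"),
        "to_jid": payload.get("toJid"),
        "account_id": payload.get("accountId"),
        "content": build_card("/yourcommand", text),
    }
```

The function does no I/O, so it can be tested with sample payloads. The HTTP route that receives the webhook and the authenticated call that sends the reply are left out.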

## Pitfalls

- Commands are account-scoped; make sure you're testing in the account where the command is configured.
- Don't rely on client-side parsing; parse the command text on your server.
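
One way to guard against both pitfalls is a server-side parser that also checks which account the event came from. This is a minimal sketch, assuming the payload carries `accountId` and `cmd` fields, with `cmd` holding the text typed after the slash command. `parse_command`, `CommandError`, `expected_account_id`, and the `echo` and `help` subcommands are hypothetical, and shell-style quoting via `shlex` is a choice made for this example.

```python
import shlex
from typing import List, Tuple

ALLOWED_SUBCOMMANDS = {"echo", "help"}  # hypothetical subcommands


class CommandError(ValueError):
    """Hypothetical error type for rejected commands."""


def parse_command(payload: dict, expected_account_id: str) -> Tuple[str, List[str]]:
    """Hypothetical parser: return (subcommand, args) or raise CommandError."""
    # Assumed field "accountId": fail loudly when testing in the wrong account.
    account_id = payload.get("accountId")
    if account_id != expected_account_id:
        raise CommandError(f"unexpected account: {account_id!r}")

    # Assumed field "cmd": treat it as untrusted raw text.
    raw = payload.get("cmd")
    if not isinstance(raw, str):
        raise CommandError("missing command text")

    try:
        # Quoted phrases stay together as a single argument.
        tokens = shlex.split(raw)
    except ValueError as exc:  # e.g. an unclosed quote
        raise CommandError(f"could not parse command: {exc}") from exc

    if not tokens:
        return "help", []

    subcommand = tokens[0].lower()
    if subcommand not in ALLOWED_SUBCOMMANDS:
        raise CommandError(f"unknown subcommand: {subcommand}")
    return subcommand, tokens[1:]
```

`shlex` treats a lone apostrophe (as in `don't`) as an unclosed quote, so plain whitespace splitting may suit free-text commands better. The account comparison is a testing aid for a single-account setup and does not replace verifying that the request came from Zoom.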

