# Token Management (Team Chat API)

## Storage

Store the following for each user:

- `access_token`
- `refresh_token`
- `expires_at` (the absolute time at which `access_token` expires, not a relative lifetime)
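
A minimal sketch of building this record from a token response. It assumes a standard OAuth 2.0 response with `expires_in` given in seconds. `TokenRecord`, `record_from_response`, and the in-memory `token_store` are hypothetical names used only for illustration.

```python
import time
from dataclasses import dataclass
from typing import Any, Dict, Optional


@dataclass
class TokenRecord:  # hypothetical per-user record
    access_token: str
    refresh_token: str
    expires_at: float  # absolute Unix timestamp, in seconds


def record_from_response(body: Dict[str, Any], now: Optional[float] = None) -> TokenRecord:
    """Convert a token response into a record with an absolute expiry."""
    if now is None:
        now = time.time()
    # Assumption: the response carries `expires_in` (seconds), as in OAuth 2.0.
    return TokenRecord(
        access_token=body["access_token"],
        refresh_token=body["refresh_token"],
        expires_at=now + body["expires_in"],
    )


# Hypothetical stand-in for a database keyed by user ID; all values are placeholders.
token_store: Dict[str, TokenRecord] = {}
token_store["user-1"] = record_from_response(
    {"access_token": "a1", "refresh_token": "r1", "expires_in": 3600},
    now=1000,
)
print(token_store["user-1"].expires_at)  # 4600
```

An absolute timestamp stays valid across process restarts, whereas a relative lifetime is only meaningful at the moment the response arrives.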

## Refresh Strategy

- Refresh just in time, when an API call fails because the access token has expired, then retry the call; or
- Refresh proactively, before making the call, when `now >= expires_at - 60s`.
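
Either option works on its own; this sketch combines them, checking the 60-second margin first and falling back to one refresh-and-retry. `api_call`, `refresh`, and `TokenExpiredError` are hypothetical stand-ins for your HTTP layer, and `refresh` is assumed to return updated values for the stored fields.

```python
import time
from typing import Any, Callable, Dict

REFRESH_MARGIN_S = 60


class TokenExpiredError(Exception):
    """Hypothetical: raised by api_call when the access token has expired."""


def needs_refresh(expires_at: float, now: float) -> bool:
    return now >= expires_at - REFRESH_MARGIN_S


def call_with_refresh(
    tokens: Dict[str, Any],
    api_call: Callable[[str], Any],  # hypothetical: takes an access token
    refresh: Callable[[str], Dict[str, Any]],  # hypothetical: takes a refresh token
    clock: Callable[[], float] = time.time,
) -> Any:
    # Proactive path: refresh before the call if expiry is within the margin.
    if needs_refresh(tokens["expires_at"], clock()):
        tokens.update(refresh(tokens["refresh_token"]))
    try:
        return api_call(tokens["access_token"])
    except TokenExpiredError:
        # Just-in-time path: refresh and retry once; a second failure propagates.
        tokens.update(refresh(tokens["refresh_token"]))
        return api_call(tokens["access_token"])


# Stubs with placeholder values that exercise the just-in-time path.
def fake_refresh(refresh_token: str) -> Dict[str, Any]:
    return {"access_token": "new-access", "refresh_token": "new-refresh", "expires_at": 4600}


def fake_api(access_token: str) -> str:
    if access_token != "new-access":
        raise TokenExpiredError()
    return "ok"


tokens = {"access_token": "old-access", "refresh_token": "old-refresh", "expires_at": 2000}
result = call_with_refresh(tokens, fake_api, fake_refresh, clock=lambda: 1000)
print(result)  # ok
```

The sketch overwrites `refresh_token` along with `access_token`, because OAuth 2.0 allows a refresh response to issue a new refresh token that replaces the old one.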

## Pitfalls

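- Refresh tokens can expire or be revoked (for example, when the user removes the app or an admin blocks it). Retrying the refresh will not help in that case; the user must authorize the app again.
- When you change the app's scopes, existing users may need to reauthorize before their tokens cover the new scopes.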
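
Both pitfalls lead to the same action: send the user back through authorization. This sketch assumes standard OAuth 2.0 conventions (an `invalid_grant` error for an expired or revoked refresh token, and a space-separated `scope` string), which you should confirm against actual Zoom responses. It also assumes you store the granted scopes for each user. The function and scope names are hypothetical.

```python
from typing import Optional, Set


def missing_scopes(granted: str, required: Set[str]) -> Set[str]:
    # Assumption: `granted` is a space-separated scope string, as in OAuth 2.0.
    return required - set(granted.split())


def needs_reauthorization(refresh_error: Optional[str], granted: str, required: Set[str]) -> bool:
    """Hypothetical helper: decide whether the user must authorize the app again."""
    # Assumption: an expired or revoked refresh token is reported as `invalid_grant`.
    if refresh_error == "invalid_grant":
        return True
    # The app now requires scopes this user never granted.
    return bool(missing_scopes(granted, required))


# Placeholder scope names, not real Zoom scopes.
required = {"scope_a", "scope_b"}
print(needs_reauthorization(None, "scope_a scope_b", required))  # False
print(needs_reauthorization(None, "scope_a", required))  # True
print(needs_reauthorization("invalid_grant", "scope_a scope_b", required))  # True
```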

