# Get Started with Team Chat

This is the fast path for Zoom Team Chat integrations.

## Step 1: Pick Integration Type First

- **User type** (Team Chat API)
  - Auth: `authorization_code` (User OAuth)
  - Endpoint family: `/v2/chat/users/...`
  - Messages appear as sent by the authorizing user

- **Bot type** (Chatbot API)
  - Auth: `client_credentials`
  - Endpoint family: `/v2/im/chat/messages`
  - Messages appear as sent by the bot

The type determines the grant type, scopes, and endpoints together, so picking the wrong one leaves all three mismatched.
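
One way to catch a mismatch early is to record the pairing in one place and check calls against it. A minimal sketch: the grant types and endpoint families come from the list above, while `IntegrationType`, `INTEGRATION_TYPES`, `check_pairing`, and the `"user"`/`"bot"` keys are hypothetical names.

```python
from dataclasses import dataclass


# Hypothetical type: pairs a grant type with its endpoint family.
@dataclass(frozen=True)
class IntegrationType:
    grant_type: str       # OAuth grant used to obtain the token
    endpoint_prefix: str  # Path prefix this token is meant for


# Hypothetical lookup table; the "user" and "bot" keys are illustrative.
INTEGRATION_TYPES = {
    "user": IntegrationType("authorization_code", "/v2/chat/users/"),
    "bot": IntegrationType("client_credentials", "/v2/im/chat/messages"),
}


def check_pairing(kind: str, grant_type: str, path: str) -> None:
    """Hypothetical helper: raise ValueError if grant or path does not fit the type."""
    expected = INTEGRATION_TYPES[kind]
    if grant_type != expected.grant_type:
        raise ValueError(f"{kind} type needs grant {expected.grant_type}, got {grant_type}")
    if not path.startswith(expected.endpoint_prefix):
        raise ValueError(f"{kind} type should call {expected.endpoint_prefix}, got {path}")
```

This sketch does not check scopes, which are configured on the app in Zoom Marketplace.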

## Step 2: Set Up App + Credentials

1. Create a **General App (OAuth)** in Zoom Marketplace.
2. Configure the scopes and feature settings for the type you picked in Step 1.
3. Gather credentials from the app config:
   - `ZOOM_CLIENT_ID`
   - `ZOOM_CLIENT_SECRET`
   - `ZOOM_BOT_JID` (bot type only)
   - `ZOOM_ACCOUNT_ID` (bot type only)
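
Failing at startup on a missing credential is easier to debug than a later auth error. A minimal sketch, assuming the credentials are stored as environment variables under the names above and that the bot type needs both bot values; `load_credentials` is a hypothetical helper.

```python
import os
from collections.abc import Mapping

COMMON_VARS = ("ZOOM_CLIENT_ID", "ZOOM_CLIENT_SECRET")
# Assumption: the bot type requires both of these values.
BOT_VARS = ("ZOOM_BOT_JID", "ZOOM_ACCOUNT_ID")


def load_credentials(kind: str, env: Mapping[str, str] = os.environ) -> dict[str, str]:
    """Hypothetical helper: return the credentials for "user" or "bot" type."""
    if kind not in ("user", "bot"):
        raise ValueError(f"unknown integration type: {kind}")
    required = COMMON_VARS + (BOT_VARS if kind == "bot" else ())
    # Treat unset and empty values alike, and report all of them at once.
    missing = [name for name in required if not env.get(name)]
    if missing:
        raise RuntimeError(f"missing environment variables: {', '.join(missing)}")
    return {name: env[name] for name in required}
```

Call `load_credentials("bot")` or `load_credentials("user")` once when the app starts.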

See: `concepts/environment-setup.md`

## Step 3A: User Type (Team Chat API)

1. Implement OAuth code flow.
2. Call `POST /v2/chat/users/me/messages` with bearer token.
3. Use OAuth endpoints correctly:
   - authorize: `https://zoom.us/oauth/authorize`
   - token exchange: `https://zoom.us/oauth/token`
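
The steps above can be sketched as three request builders and a sender. This is a minimal sketch, assuming the API host is `https://api.zoom.us`, the token endpoint accepts HTTP Basic client authentication, and the message body uses `message` and `to_channel` fields; verify these against the current Zoom API reference. All function names are hypothetical.

```python
import base64
import json
from urllib.parse import urlencode
from urllib.request import Request, urlopen

AUTHORIZE_URL = "https://zoom.us/oauth/authorize"
TOKEN_URL = "https://zoom.us/oauth/token"
API_HOST = "https://api.zoom.us"  # Assumption: API host


def authorize_url(client_id: str, redirect_uri: str, state: str) -> str:
    """Hypothetical helper: URL the user visits to grant access."""
    query = urlencode({
        "response_type": "code",
        "client_id": client_id,
        "redirect_uri": redirect_uri,
        "state": state,  # Random per-request value, compared again on the callback
    })
    return f"{AUTHORIZE_URL}?{query}"


def token_request(client_id: str, client_secret: str, code: str, redirect_uri: str) -> Request:
    """Hypothetical helper: request that exchanges the code for a token."""
    # Assumption: client credentials are sent with HTTP Basic auth.
    basic = base64.b64encode(f"{client_id}:{client_secret}".encode()).decode()
    body = urlencode({
        "grant_type": "authorization_code",
        "code": code,
        "redirect_uri": redirect_uri,
    }).encode()
    headers = {
        "Authorization": f"Basic {basic}",
        "Content-Type": "application/x-www-form-urlencoded",
    }
    return Request(TOKEN_URL, data=body, headers=headers, method="POST")


def channel_message_request(access_token: str, channel_id: str, text: str) -> Request:
    """Hypothetical helper: request that posts a message as the user."""
    # Assumption: body field names "message" and "to_channel".
    body = json.dumps({"message": text, "to_channel": channel_id}).encode()
    headers = {
        "Authorization": f"Bearer {access_token}",
        "Content-Type": "application/json",
    }
    url = f"{API_HOST}/v2/chat/users/me/messages"
    return Request(url, data=body, headers=headers, method="POST")


def send(request: Request) -> dict:
    """Hypothetical helper: perform the request and decode the JSON response."""
    with urlopen(request, timeout=10) as response:
        return json.load(response)
```

In the redirect handler, check `state`, pass `token_request(...)` to `send`, then use the returned `access_token` with `channel_message_request(...)`. Keeping the builders separate from `send` lets you test them without network access.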

See:
- `examples/oauth-setup.md`
- `examples/send-message.md`

## Step 3B: Bot Type (Chatbot API)

1. Get token via `grant_type=client_credentials`.
2. Call `POST /v2/im/chat/messages`.
3. Add webhook endpoint for interactive events.
4. Use `https://zoom.us/oauth/token` for `client_credentials` token requests.
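
The token and message calls might look like the following. This is a minimal sketch: the API host is `https://api.zoom.us`, the token endpoint accepts HTTP Basic client authentication, and the body uses `robot_jid`, `to_jid`, `account_id`, and a `content` object; your app may need more fields, so verify against the current Zoom API reference. All function names are hypothetical.

```python
import base64
import json
from urllib.parse import urlencode
from urllib.request import Request, urlopen

TOKEN_URL = "https://zoom.us/oauth/token"
API_HOST = "https://api.zoom.us"  # API host


def bot_token_request(client_id: str, client_secret: str) -> Request:
    """Hypothetical helper: request for a client_credentials token."""
    # Client credentials are sent with HTTP Basic auth.
    basic = base64.b64encode(f"{client_id}:{client_secret}".encode()).decode()
    body = urlencode({"grant_type": "client_credentials"}).encode()
    headers = {
        "Authorization": f"Basic {basic}",
        "Content-Type": "application/x-www-form-urlencoded",
    }
    return Request(TOKEN_URL, data=body, headers=headers, method="POST")


def bot_message_request(
    access_token: str, bot_jid: str, account_id: str, to_jid: str, text: str
) -> Request:
    """Hypothetical helper: request that posts a message as the bot."""
    payload = {
        "robot_jid": bot_jid,      # ZOOM_BOT_JID
        "account_id": account_id,  # ZOOM_ACCOUNT_ID
        "to_jid": to_jid,          # Recipient user or channel JID
        "content": {"body": [{"type": "message", "text": text}]},
    }
    headers = {
        "Authorization": f"Bearer {access_token}",
        "Content-Type": "application/json",
    }
    url = f"{API_HOST}/v2/im/chat/messages"
    return Request(url, data=json.dumps(payload).encode(), headers=headers, method="POST")


def send(request: Request) -> dict:
    """Hypothetical helper: perform the request and decode the JSON response."""
    with urlopen(request, timeout=10) as response:
        return json.load(response)
```

The `client_credentials` grant has no redirect or user consent step: pass `bot_token_request(...)` to `send`, then use the returned `access_token` with `bot_message_request(...)`.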

See:
- `examples/chatbot-setup.md`
- `concepts/webhooks.md`
- `references/message-cards.md`
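
The webhook endpoint should confirm that an event came from Zoom before acting on it. A minimal sketch, assuming an HMAC-SHA256 scheme keyed by the app's webhook secret token: the `v0:{timestamp}:{body}` message format, the `v0=` signature prefix, and the `plainToken`/`encryptedToken` fields are assumptions to verify against `concepts/webhooks.md`. All function names are hypothetical.

```python
import hashlib
import hmac


def _hmac_hex(secret_token: str, message: bytes) -> str:
    """Hypothetical helper: hex HMAC-SHA256 digest of message."""
    return hmac.new(secret_token.encode(), message, hashlib.sha256).hexdigest()


def verify_signature(secret_token: str, timestamp: str, raw_body: bytes, signature: str) -> bool:
    """Hypothetical helper: check the signature sent with an event."""
    # Assumption: signed message is "v0:{timestamp}:{body}", signature is prefixed "v0=".
    message = b"v0:" + timestamp.encode() + b":" + raw_body
    expected = "v0=" + _hmac_hex(secret_token, message)
    # Constant-time comparison avoids leaking how much of the signature matched.
    return hmac.compare_digest(expected.encode(), signature.encode())


def url_validation_response(secret_token: str, plain_token: str) -> dict:
    """Hypothetical helper: JSON body answering an endpoint validation challenge."""
    # Assumption: field names "plainToken" and "encryptedToken".
    return {
        "plainToken": plain_token,
        "encryptedToken": _hmac_hex(secret_token, plain_token.encode()),
    }
```

Pass the raw request bytes to `verify_signature`, since parsing and re-serializing the JSON can change them and break the match.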

## Step 4: Validate with a Minimal Smoke Test

- User type: send one plain-text message to a channel.
- Bot type: send one plain-text message as the bot.
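
Either check reduces to one authenticated POST whose result you can read. A minimal sketch, assuming you already have an access token plus the full URL and payload for your integration type; `smoke_test` and its `opener` parameter are hypothetical.

```python
import json
from urllib.error import HTTPError
from urllib.request import Request, urlopen


def smoke_test(url: str, access_token: str, payload: dict, opener=urlopen) -> tuple[bool, str]:
    """Hypothetical helper: send one message and return (succeeded, details)."""
    request = Request(
        url,
        data=json.dumps(payload).encode(),
        headers={
            "Authorization": f"Bearer {access_token}",
            "Content-Type": "application/json",
        },
        method="POST",
    )
    try:
        # opener defaults to urlopen; tests can pass a stub instead.
        with opener(request, timeout=10) as response:
            return True, response.read().decode()
    except HTTPError as error:
        # Keep the response body, which may explain the failure.
        return False, f"HTTP {error.code}: {error.read().decode()}"
```

If the call fails with an auth error, recheck that the grant type, scopes, and endpoint all match the type picked in Step 1.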

Once that message arrives, add advanced features (buttons, forms, slash commands).
