# API Reference Pointers

This doc is intentionally lightweight; use the official Zoom REST API reference for the authoritative request and response schemas.

## Team Chat API (user-level)

- Send message: `POST /v2/chat/users/me/messages`
- Typical tasks:
  - list channels
  - post to a channel or send a direct message (DM)
  - reply in a thread
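
A minimal sketch of how channel posts and DMs could share the send-message endpoint. The method and path come from this doc. The request uses the host `https://api.zoom.us`, bearer-token auth, and the body fields `message`, `to_channel`, and `to_contact`. The helper `build_user_message_request` and its parameters are hypothetical.

```python
import json
import urllib.request

# REST host. The path below comes from this doc.
BASE_URL = "https://api.zoom.us"


def build_user_message_request(token, message, *, to_channel=None,
                               to_contact=None):
    """Hypothetical helper: build (but do not send) a user-level message request."""
    # Require exactly one destination: a channel or a DM recipient.
    if (to_channel is None) == (to_contact is None):
        raise ValueError("pass exactly one of to_channel or to_contact")

    body = {"message": message}
    if to_channel is not None:
        body["to_channel"] = to_channel
    else:
        body["to_contact"] = to_contact

    return urllib.request.Request(
        f"{BASE_URL}/v2/chat/users/me/messages",
        data=json.dumps(body).encode("utf-8"),
        headers={
            "Authorization": f"Bearer {token}",
            "Content-Type": "application/json",
        },
        method="POST",
    )


# Placeholder values; nothing is sent over the network here.
request = build_user_message_request(
    "USER_ACCESS_TOKEN", "Hello", to_channel="CHANNEL_ID"
)
```

Building the request separately lets you inspect the payload first; pass it to `urllib.request.urlopen` to send it.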

## Chatbot API (bot-level)

- Send bot message: `POST /v2/im/chat/messages`
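
A minimal sketch of a bot-level message request. Only the method and path come from this doc. The host, bearer-token auth, the fields `robot_jid`, `to_jid`, and `account_id`, and the `content` layout (`head` plus a `body` list) are assumptions; the official schema may require additional fields. The helper `build_bot_message_request` and its parameters are hypothetical.

```python
import json
import urllib.request

# Assumption: REST host. The path below comes from this doc.
BASE_URL = "https://api.zoom.us"


def build_bot_message_request(token, robot_jid, to_jid, account_id, title, text):
    """Hypothetical helper: build (but do not send) a chatbot message request."""
    # Assumption: field names and content layout; check the official schema.
    body = {
        "robot_jid": robot_jid,    # the bot that sends the message
        "to_jid": to_jid,          # the user or channel that receives it
        "account_id": account_id,
        "content": {
            "head": {"text": title},
            "body": [{"type": "message", "text": text}],
        },
    }
    return urllib.request.Request(
        f"{BASE_URL}/v2/im/chat/messages",
        data=json.dumps(body).encode("utf-8"),
        headers={
            "Authorization": f"Bearer {token}",  # assumption: bearer auth
            "Content-Type": "application/json",
        },
        method="POST",
    )


# Placeholder values; nothing is sent over the network here.
request = build_bot_message_request(
    "BOT_ACCESS_TOKEN", "ROBOT_JID", "TO_JID", "ACCOUNT_ID", "Status", "Build passed"
)
```

Unlike the user-level path, this path has no `users/me` segment, so this sketch identifies the sender in the request body.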

## Notes

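- If you see "invalid access token" errors, check:
  - the app type (General App OAuth vs. other app types)
  - whether the token has the scopes the endpoint requires
  - whether the user re-consented after scope changes (a token issued before the change does not gain newly added scopes)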
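
The scope and re-consent checks can be sketched as a set difference, assuming the token response reports granted scopes as a space-delimited `scope` string (the OAuth 2.0 convention). The helper `missing_scopes` and the names `scope_a`, `scope_b`, and `scope_c` are hypothetical placeholders; take real scope names from the official reference.

```python
def missing_scopes(granted, required):
    """Hypothetical helper: return required scopes absent from the token, sorted."""
    # Assumption: `granted` is a space-delimited scope string.
    return sorted(set(required) - set(granted.split()))


# Hypothetical token response and scope names, for illustration only.
token_response = {"scope": "scope_a scope_b"}
missing = missing_scopes(token_response["scope"], {"scope_a", "scope_c"})
print(missing)  # ['scope_c']
```

If a scope is missing here but is already configured on the app, the user likely needs to re-consent so a new token is issued.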

