# Zoom Team Chat Environment Variables

## Standard `.env` keys

| Variable | Required | Used for | Where to find |
| --- | --- | --- | --- |
| `ZOOM_CLIENT_ID` | Yes | Team Chat app OAuth identity | Zoom Marketplace -> Team Chat app -> App Credentials |
| `ZOOM_CLIENT_SECRET` | Yes | OAuth token exchange | Zoom Marketplace -> Team Chat app -> App Credentials |
| `ZOOM_REDIRECT_URI` | For the OAuth code flow | Callback URL for app installs and authorization | Zoom Marketplace -> OAuth redirect/allow list |
| `ZOOM_BOT_JID` | For chatbot flows | Identifier (JID) of the chatbot | Team Chat app/chatbot configuration, available after setup |
| `ZOOM_SECRET_TOKEN` | Recommended | Event/webhook signature verification | Zoom Marketplace -> Event Subscriptions -> Secret Token |
| `ZOOM_VERIFICATION_TOKEN` | Legacy only | Legacy event/webhook verification | Zoom Marketplace legacy fields (older apps) |
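
Because some keys are required only for certain flows, it can help to check them at startup. This is a minimal sketch, assuming the `.env` file has already been loaded into the process environment. The `missing_keys` helper and the flow names `oauth_code` and `chatbot` are hypothetical labels for the table's "Required" column.

```python
import os
from collections.abc import Iterable, Mapping

# Keys marked "Yes" in the table.
ALWAYS_REQUIRED = ("ZOOM_CLIENT_ID", "ZOOM_CLIENT_SECRET")

# Hypothetical flow names mapped to the keys each flow additionally needs.
REQUIRED_BY_FLOW = {
    "oauth_code": ("ZOOM_REDIRECT_URI",),
    "chatbot": ("ZOOM_BOT_JID",),
}


def missing_keys(
    flows: Iterable[str], env: Mapping[str, str] = os.environ
) -> list[str]:
    """Hypothetical helper: return required keys that are unset or blank."""
    required = list(ALWAYS_REQUIRED)
    for flow in flows:
        required.extend(REQUIRED_BY_FLOW[flow])
    return [key for key in required if not env.get(key, "").strip()]


# Placeholder values, not real credentials.
sample_env = {"ZOOM_CLIENT_ID": "id", "ZOOM_CLIENT_SECRET": "secret"}
print(missing_keys(["chatbot"], sample_env))  # ['ZOOM_BOT_JID']
```

Returning every missing key at once lets the app report all configuration gaps in a single startup error.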

## Runtime-only values

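These values are issued by the OAuth token exchange at runtime rather than copied from Zoom Marketplace:

- `ZOOM_ACCESS_TOKEN`: authorizes API calls until it expires.
- `ZOOM_REFRESH_TOKEN`: exchanged for a new access token when the current one expires.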
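
To show how these tokens relate to `ZOOM_CLIENT_ID` and `ZOOM_CLIENT_SECRET`, here is a minimal sketch of a standard OAuth 2.0 refresh request. The token URL and the use of HTTP Basic client authentication are assumptions to confirm against Zoom's OAuth documentation, and `build_refresh_request` is a hypothetical helper. It builds the request without sending it.

```python
import base64
import urllib.parse
import urllib.request

# Assumption: Zoom's OAuth token endpoint; confirm against current docs.
TOKEN_URL = "https://zoom.us/oauth/token"


def build_refresh_request(
    client_id: str, client_secret: str, refresh_token: str
) -> urllib.request.Request:
    """Hypothetical helper: build (but do not send) a refresh-token request."""
    # Assumption: the client authenticates with HTTP Basic (client_id:client_secret).
    credentials = base64.b64encode(f"{client_id}:{client_secret}".encode()).decode()
    body = urllib.parse.urlencode(
        {"grant_type": "refresh_token", "refresh_token": refresh_token}
    ).encode()
    return urllib.request.Request(
        TOKEN_URL,
        data=body,
        headers={
            "Authorization": f"Basic {credentials}",
            "Content-Type": "application/x-www-form-urlencoded",
        },
        method="POST",
    )


# Placeholder values, not real credentials.
request = build_refresh_request("id", "secret", "old-refresh-token")
print(request.get_method(), request.full_url)  # POST https://zoom.us/oauth/token
```

Send the request with `urllib.request.urlopen(request)` and store the returned tokens. If the response includes a new refresh token, save it in place of the old one; since these values change at runtime, a secure token store is usually a better home for them than a static `.env` file.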

## Notes

- Prefer signature verification with `ZOOM_SECRET_TOKEN` over the legacy `ZOOM_VERIFICATION_TOKEN` check.
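
The following is a minimal sketch of secret-token signature verification using HMAC-SHA256. It assumes the signed message has the form `v0:{timestamp}:{raw body}`, that the signature has the form `v0={hex digest}`, and that the two values arrive in the `x-zm-request-timestamp` and `x-zm-signature` headers; confirm these against Zoom's webhook documentation. The `sign` and `is_valid_signature` helpers are hypothetical.

```python
import hashlib
import hmac


def sign(secret_token: str, timestamp: str, raw_body: bytes) -> str:
    """Hypothetical helper: compute the expected signature for a request."""
    # Assumption: message format is v0:{timestamp}:{raw body}.
    message = b"v0:" + timestamp.encode() + b":" + raw_body
    digest = hmac.new(secret_token.encode(), message, hashlib.sha256).hexdigest()
    # Assumption: the signature header value is "v0=" plus the hex digest.
    return f"v0={digest}"


def is_valid_signature(
    secret_token: str, timestamp: str, raw_body: bytes, signature: str
) -> bool:
    """Hypothetical helper: compare signatures in constant time."""
    expected = sign(secret_token, timestamp, raw_body)
    return hmac.compare_digest(expected.encode(), signature.encode())


# Placeholder values; in practice the secret comes from ZOOM_SECRET_TOKEN.
body = b'{"event":"example"}'
signature = sign("secret-token", "1700000000", body)
print(is_valid_signature("secret-token", "1700000000", body, signature))  # True
print(is_valid_signature("secret-token", "1700000000", b"{}", signature))  # False
```

Verify against the raw request bytes, since re-serializing parsed JSON can change whitespace or key order and break the match. Unlike a static token comparison, the signature depends on the body, so a modified payload fails verification.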
