# Error Codes (Common Patterns)

## Auth Errors

- `Invalid access token`:
  - wrong token type (a bot token used for a user API, or vice versa)
  - token is missing the scopes the endpoint requires
  - token has expired or been revoked
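
The causes above can be narrowed down locally before retrying a call. This is a minimal sketch, assuming you record each token's type, granted scopes, and expiry time when you obtain it. `TokenInfo`, `diagnose_token`, and the scope names are hypothetical and are not part of any Zoom SDK.

```python
import time
from dataclasses import dataclass
from typing import FrozenSet, List


@dataclass(frozen=True)
class TokenInfo:
    """Hypothetical record of what you stored when the token was issued."""

    kind: str               # "bot" or "user" (labels assumed for this sketch)
    scopes: FrozenSet[str]  # scopes granted to the token
    expires_at: float       # expiry time as Unix seconds


def diagnose_token(
    token: TokenInfo,
    required_kind: str,
    required_scopes: FrozenSet[str],
    now: float,
) -> List[str]:
    """Return the likely causes of an `Invalid access token` error."""
    causes = []
    if token.kind != required_kind:
        causes.append(f"wrong token type: have {token.kind}, need {required_kind}")
    missing = sorted(required_scopes - token.scopes)
    if missing:
        causes.append("missing scopes: " + ", ".join(missing))
    if now >= token.expires_at:
        causes.append("token expired")
    if not causes:
        # Revocation happens server-side, so it is not visible in local metadata.
        causes.append("no local cause found; token may be revoked")
    return causes


# "example:read" and "example:write" are placeholder scope names.
token = TokenInfo("bot", frozenset({"example:read"}), time.time() + 3600)
print(diagnose_token(token, "user", frozenset({"example:write"}), time.time()))
```

The function collects every matching cause instead of stopping at the first, because one token can fail several checks at once.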

## Webhook Errors

- No events received:
  - endpoint is not publicly reachable
  - endpoint verification is failing
  - wrong event subscription, or subscription configured on the wrong app or account
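
For the verification case, here is a minimal sketch of a challenge-response handler. It assumes the challenge arrives as an `endpoint.url_validation` event carrying `payload.plainToken`, and that the expected reply echoes `plainToken` along with an `encryptedToken` (the hex HMAC-SHA256 of `plainToken`, keyed with the app's secret token). Confirm these names against the current Zoom webhook docs. `build_validation_response` is a hypothetical helper.

```python
import hashlib
import hmac
from typing import Optional


def build_validation_response(event: dict, secret_token: str) -> Optional[dict]:
    """Hypothetical helper: return the reply body for a validation challenge.

    Returns None for any other event so the caller can route it normally.
    """
    # Assumption: event name and field names follow the shape described above.
    if event.get("event") != "endpoint.url_validation":
        return None
    plain_token = event["payload"]["plainToken"]
    # HMAC-SHA256 of the challenge token, keyed with the secret, as lowercase hex.
    encrypted_token = hmac.new(
        secret_token.encode("utf-8"),
        plain_token.encode("utf-8"),
        hashlib.sha256,
    ).hexdigest()
    return {"plainToken": plain_token, "encryptedToken": encrypted_token}


# Placeholder values for illustration only.
challenge = {"event": "endpoint.url_validation", "payload": {"plainToken": "abc123"}}
print(build_validation_response(challenge, "my-secret-token"))
```

If the challenge reaches your handler but verification still fails, check that the secret belongs to the same app as the subscription: a different key produces a different digest.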

## Message Rendering Issues

- Card not rendering:
  - payload is not valid JSON
  - payload uses unsupported component types
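
Both causes can be caught before sending. This is a minimal sketch of a pre-send check, assuming components sit in a `content.body` list and each has a `type` field. `check_card` is hypothetical, and the example type names are assumptions; take the real list of supported types from the Zoom docs.

```python
import json
from typing import AbstractSet, List


def check_card(raw: str, supported_types: AbstractSet[str]) -> List[str]:
    """Hypothetical helper: return problems found in a serialized card payload."""
    try:
        payload = json.loads(raw)
    except json.JSONDecodeError as err:
        return [f"invalid JSON at line {err.lineno}, column {err.colno}: {err.msg}"]

    # Assumption: components live under content.body.
    content = payload.get("content") if isinstance(payload, dict) else None
    body = content.get("body") if isinstance(content, dict) else None
    if not isinstance(body, list):
        return ["content.body is missing or is not a list"]

    problems = []
    for index, item in enumerate(body):
        # Non-object entries have no type, so they are reported as None.
        kind = item.get("type") if isinstance(item, dict) else None
        if not isinstance(kind, str) or kind not in supported_types:
            problems.append(f"body[{index}]: unsupported type {kind!r}")
    return problems


# Assumed type names, for illustration only.
supported = {"message", "actions"}
card = '{"content": {"body": [{"type": "message"}, {"type": "carousel"}]}}'
print(check_card(card, supported))  # ["body[1]: unsupported type 'carousel'"]
```

The sketch only inspects top-level components; nested components would need the same check applied recursively.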

