# JID Formats (Quick Guide)

A JID (Jabber ID) is the identifier for a user or bot in Zoom Team Chat.

## Practical Tips

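- Treat JIDs as opaque identifiers: use the whole value and don’t infer meaning from its parts.
- Store them exactly as received, with no trimming, case changes, or other normalization.
- Don’t parse their structure unless Zoom explicitly documents the format you need.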
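
A minimal sketch of these tips, assuming your app keeps JIDs in a lookup keyed by its own user IDs. `JidStore`, its methods, the in-memory dict, and the sample values are hypothetical: they are not part of any Zoom SDK, and the sample JID does not reflect a real format.

```python
class JidStore:
    """Hypothetical helper (not a Zoom API) that keeps JIDs as opaque strings."""

    def __init__(self) -> None:
        # Assumption: an in-memory dict stands in for your real database.
        self._jids: dict[str, str] = {}

    def save(self, app_user_id: str, jid: str) -> None:
        # Check only that a value is present; make no assumptions about format.
        if not isinstance(jid, str) or not jid:
            raise ValueError("jid must be a non-empty string")
        # Store as received: no strip(), lower(), or split().
        self._jids[app_user_id] = jid

    def load(self, app_user_id: str) -> str:
        # Return the stored value unchanged (raises KeyError if unknown).
        return self._jids[app_user_id]

    def matches(self, app_user_id: str, incoming_jid: str) -> bool:
        # Compare whole values, never substrings or parsed parts.
        return self._jids.get(app_user_id) == incoming_jid


store = JidStore()
# Placeholder values for illustration only; not a real JID format.
store.save("app-user-1", "Placeholder-JID-Value")
print(store.load("app-user-1"))  # prints "Placeholder-JID-Value"
```

Because nothing here depends on the internal layout of a JID, the code should keep working if that layout differs between users and bots or changes later.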

