# Message Card Components Reference

Reference for the components used to build rich, interactive messages in Zoom Team Chat chatbots.

## Card Structure

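Every chatbot message wraps its card in a `content` object with an optional `head` and a `body` array of components. The `//` comments in the snippets are explanatory only; JSON does not allow comments, so remove them from any payload you send: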

```javascript
{
  "content": {
    "head": {          // Optional header
      "text": "Title",
      "sub_head": { "text": "Subtitle" }
    },
    "body": [          // Array of components
      { "type": "message", "text": "Content" },
      { "type": "actions", "items": [...] }
      // ... more components
    ]
  }
}
```
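
A minimal sketch of building this structure in code, so the header is only included when there is a title. The `buildCard` helper is hypothetical (not part of any Zoom SDK), and it builds only the `content` object; any other fields the send request needs are left out.

```javascript
// Hypothetical helper: wraps components in the content/head/body shape.
function buildCard(body, title, subtitle) {
  const content = {};
  if (title) {
    // The header is optional, so add it only when a title is given.
    content.head = { text: title };
    if (subtitle) {
      content.head.sub_head = { text: subtitle };
    }
  }
  content.body = body;
  return { content };
}

const card = buildCard([{ type: "message", text: "Content" }], "Title", "Subtitle");

// Serializing the object yields strict JSON (quoted keys, no comments).
const payload = JSON.stringify(card);
```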

## Components Catalog

### Text Components

#### message
Plain text content.

```javascript
{
  "type": "message",
  "text": "Hello, this is plain text"
}
```

#### header
Title text with optional bold or italic styling.

```javascript
{
  "type": "header",
  "text": "Main Heading",
  "style": {
    "bold": true,
    "italic": false
  }
}
```

#### styled_text
Text with Markdown-like inline styling (bold, italic, code).

```javascript
{
  "type": "styled_text",
  "text": "**Bold** *italic* `code`"
}
```

### Interactive Components

#### actions (Buttons)
Clickable buttons that trigger webhooks. Each button has a visible label (`text`), an identifier (`value`), and a `style`.

```javascript
{
  "type": "actions",
  "items": [
    {
      "text": "Approve",
      "value": "approve",
      "style": "Primary"      // Primary, Danger, Default
    },
    {
      "text": "Reject",
      "value": "reject",
      "style": "Danger"
    }
  ]
}
```

**Styles**:
- `Primary` - Blue button
- `Danger` - Red button
- `Default` - Gray button
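
One way to catch a mistyped style early is to check it against this list. The sketch below uses a hypothetical `button` helper and the three style names above.

```javascript
// The three styles listed above.
const BUTTON_STYLES = ["Primary", "Danger", "Default"];

// Hypothetical helper: builds one entry of an actions "items" array.
function button(text, value, style = "Default") {
  if (!BUTTON_STYLES.includes(style)) {
    throw new Error(`Unknown button style: ${style}`);
  }
  return { text, value, style };
}

const actions = {
  type: "actions",
  items: [
    button("Approve", "approve", "Primary"),
    button("Reject", "reject", "Danger")
  ]
};
```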

#### dropdown
Select menu. Each entry in `select_items` has a visible label (`text`) and an identifier (`value`).

```javascript
{
  "type": "dropdown",
  "select_items": [
    { "text": "Option 1", "value": "opt1" },
    { "text": "Option 2", "value": "opt2" }
  ]
}
```
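
Options often come from application data rather than literals. A minimal sketch, assuming hypothetical records with `id` and `label` properties and a hypothetical `dropdown` helper; the cap of 100 comes from the Limitations table.

```javascript
const MAX_DROPDOWN_OPTIONS = 100;

// Hypothetical helper: maps { id, label } records to select_items.
function dropdown(records) {
  if (records.length > MAX_DROPDOWN_OPTIONS) {
    throw new RangeError(`Too many options: ${records.length}`);
  }
  return {
    type: "dropdown",
    // Numeric ids are converted to strings, like the values in the example above.
    select_items: records.map(({ id, label }) => ({ text: label, value: String(id) }))
  };
}

const menu = dropdown([
  { id: 1, label: "Option 1" },
  { id: 2, label: "Option 2" }
]);
```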

#### form_field
Text input field.

```javascript
{
  "type": "form_field",
  "editable": true,
  "text": "Enter your name"
}
```

### Layout Components

#### section
Groups components together, with an optional colored sidebar.

```javascript
{
  "type": "section",
  "sidebar_color": "#3b82f6",      // Hex color
  "sections": [
    { "type": "message", "text": "Grouped content" }
  ]
}
```

**Common colors**:
- Success: `#10b981` (green)
- Error: `#ef4444` (red)
- Warning: `#f59e0b` (orange)
- Info: `#3b82f6` (blue)
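
Keeping these colors in one lookup table avoids repeating hex values across cards. In this sketch the `statusSection` helper, the status names, and the fallback to the info color are illustrative assumptions.

```javascript
// Sidebar colors keyed by illustrative status names.
const STATUS_COLORS = {
  success: "#10b981",
  error: "#ef4444",
  warning: "#f59e0b",
  info: "#3b82f6"
};

// Hypothetical helper: a one-message section colored by status.
function statusSection(status, text) {
  return {
    type: "section",
    // Assumption: unknown statuses fall back to the neutral info color.
    sidebar_color: STATUS_COLORS[status] ?? STATUS_COLORS.info,
    sections: [{ type: "message", text }]
  };
}

const section = statusSection("error", "Database connection failed");
```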

#### fields
Key-value pairs displayed in columns.

```javascript
{
  "type": "fields",
  "items": [
    { "key": "Status", "value": "Active" },
    { "key": "Priority", "value": "High" },
    { "key": "Assignee", "value": "John Doe" }
  ]
}
```
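
Because each item is a key-value pair, a plain object maps onto `items` directly. A minimal sketch with a hypothetical `fields` helper, assuming values should be sent as strings:

```javascript
// Hypothetical helper: turns a plain object into a fields component.
function fields(data) {
  return {
    type: "fields",
    items: Object.entries(data).map(([key, value]) => ({
      key,
      value: String(value) // Assumption: values are sent as strings.
    }))
  };
}

const details = fields({ Status: "Active", Priority: "High", Retries: 3 });
```

`Object.entries` keeps insertion order for ordinary string keys but lists integer-like keys first, so avoid purely numeric keys if display order matters.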

#### divider
Horizontal line separator.

```javascript
{
  "type": "divider"
}
```

### Media Components

#### attachments
Image with a title, a description, and an optional link.

```javascript
{
  "type": "attachments",
  "img_url": "https://example.com/image.jpg",
  "resource_url": "https://example.com/full-page",
  "information": {
    "title": { "text": "Image Title" },
    "description": { "text": "Click to view" }
  }
}
```

## Complete Examples

### Build Notification

```javascript
{
  "content": {
    "head": {
      "text": "Build #123 Complete",
      "sub_head": { "text": "main branch" }
    },
    "body": [
      {
        "type": "section",
        "sidebar_color": "#10b981",
        "sections": [
          { "type": "message", "text": "✅ Build completed successfully" }
        ]
      },
      {
        "type": "fields",
        "items": [
          { "key": "Branch", "value": "main" },
          { "key": "Commit", "value": "abc123" },
          { "key": "Duration", "value": "2m 34s" }
        ]
      },
      {
        "type": "actions",
        "items": [
          { "text": "View Logs", "value": "view_logs", "style": "Primary" },
          { "text": "Deploy", "value": "deploy", "style": "Default" }
        ]
      }
    ]
  }
}
```
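
The same card can be generated from build data. This sketch assumes a hypothetical `build` object (`number`, `branch`, `commit`, `seconds`, `ok`) and two hypothetical helpers; hiding the Deploy button on failure is a design choice for the example, not a platform rule.

```javascript
// Hypothetical helper: formats whole seconds as minutes and seconds.
function formatDuration(seconds) {
  return `${Math.floor(seconds / 60)}m ${seconds % 60}s`;
}

// Hypothetical helper: builds the notification card from build data.
function buildNotification(build) {
  const buttons = [{ text: "View Logs", value: "view_logs", style: "Primary" }];
  if (build.ok) {
    // Assumption: only successful builds should offer deployment.
    buttons.push({ text: "Deploy", value: "deploy", style: "Default" });
  }
  return {
    content: {
      head: {
        text: `Build #${build.number} ${build.ok ? "Complete" : "Failed"}`,
        sub_head: { text: `${build.branch} branch` }
      },
      body: [
        {
          type: "section",
          sidebar_color: build.ok ? "#10b981" : "#ef4444",
          sections: [
            { type: "message", text: build.ok ? "✅ Build completed successfully" : "❌ Build failed" }
          ]
        },
        {
          type: "fields",
          items: [
            { key: "Branch", value: build.branch },
            { key: "Commit", value: build.commit },
            { key: "Duration", value: formatDuration(build.seconds) }
          ]
        },
        { type: "actions", items: buttons }
      ]
    }
  };
}

const notification = buildNotification({
  number: 123, branch: "main", commit: "abc123", seconds: 154, ok: true
});
```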

### Approval Request

```javascript
{
  "content": {
    "head": {
      "text": "Expense Approval Required"
    },
    "body": [
      { "type": "message", "text": "John Doe submitted an expense report" },
      {
        "type": "fields",
        "items": [
          { "key": "Amount", "value": "$500.00" },
          { "key": "Category", "value": "Travel" },
          { "key": "Date", "value": "Feb 9, 2026" }
        ]
      },
      { "type": "divider" },
      {
        "type": "actions",
        "items": [
          { "text": "Approve", "value": "approve_500", "style": "Primary" },
          { "text": "Reject", "value": "reject_500", "style": "Danger" },
          { "text": "View Details", "value": "details_500", "style": "Default" }
        ]
      }
    ]
  }
}
```
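
The button values above follow an `action_number` pattern, which lets one handler recover both the action and the item it applies to. A minimal sketch, assuming that pattern is your own convention and that you have already extracted the clicked button's `value` from the webhook payload; `parseActionValue` is a hypothetical name.

```javascript
// Hypothetical helper: splits a value such as "approve_500" into its parts.
// Assumption: values are a lowercase action, an underscore, then digits.
function parseActionValue(value) {
  const match = /^([a-z]+)_(\d+)$/.exec(value);
  if (!match) {
    return null; // The value does not follow the convention.
  }
  return { action: match[1], id: match[2] };
}

const parsed = parseActionValue("approve_500"); // { action: "approve", id: "500" }
```

A unique request ID is likely a safer suffix than an amount, since two expense reports can share the same total.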

### Error Notification

```javascript
{
  "content": {
    "head": {
      "text": "⚠️ Service Alert"
    },
    "body": [
      {
        "type": "section",
        "sidebar_color": "#ef4444",
        "sections": [
          { "type": "message", "text": "Database connection failed" }
        ]
      },
      {
        "type": "fields",
        "items": [
          { "key": "Service", "value": "api-prod" },
          { "key": "Error", "value": "Connection timeout" },
          { "key": "Time", "value": "2026-02-09 18:30:00 UTC" }
        ]
      },
      {
        "type": "actions",
        "items": [
          { "text": "View Logs", "value": "logs", "style": "Primary" },
          { "text": "Acknowledge", "value": "ack", "style": "Default" }
        ]
      }
    ]
  }
}
```
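
The `Time` field names its time zone explicitly, so readers in different regions see an unambiguous value. One way to produce that format, sketched with a hypothetical `formatUtc` helper:

```javascript
// Hypothetical helper: formats a Date as "YYYY-MM-DD HH:MM:SS UTC".
function formatUtc(date) {
  // toISOString() is always in UTC; keep the first 19 characters
  // (date and time to the second) and replace the "T" separator.
  return `${date.toISOString().slice(0, 19).replace("T", " ")} UTC`;
}

const timeField = {
  key: "Time",
  value: formatUtc(new Date("2026-02-09T18:30:00Z")) // "2026-02-09 18:30:00 UTC"
};
```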

## Limitations

| Element | Limit |
|-----------|-------|
| Message text | 4,096 characters |
| Button text | 40 characters |
| Field key/value | 256 characters each |
| Dropdown options | 100 options |
| Buttons per message | 5 buttons |
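
These limits can be checked before a card is sent. A minimal sketch with a hypothetical `validateCard` function.

```javascript
// Values copied from the limits table.
const LIMITS = { message: 4096, button: 40, field: 256, options: 100, buttons: 5 };

// Hypothetical validator: returns a list of limit violations (empty if none).
function validateCard(card) {
  const errors = [];
  let buttonCount = 0;

  const check = (label, actual, max) => {
    if (actual > max) errors.push(`${label}: ${actual} exceeds ${max}`);
  };

  const visit = (component) => {
    switch (component.type) {
      case "message":
        check("Message text", component.text.length, LIMITS.message);
        break;
      case "actions":
        buttonCount += component.items.length;
        component.items.forEach((b) => check("Button text", b.text.length, LIMITS.button));
        break;
      case "fields":
        component.items.forEach((f) => {
          check("Field key", f.key.length, LIMITS.field);
          check("Field value", f.value.length, LIMITS.field);
        });
        break;
      case "dropdown":
        check("Dropdown options", component.select_items.length, LIMITS.options);
        break;
      case "section":
        // Sections nest components, so validate their children too.
        component.sections.forEach(visit);
        break;
    }
  };

  card.content.body.forEach(visit);
  check("Buttons per message", buttonCount, LIMITS.buttons);
  return errors;
}

// Six buttons is one over the limit.
const items = Array.from({ length: 6 }, (_, i) => ({ text: `Option ${i}`, value: `opt${i}` }));
const problems = validateCard({ content: { body: [{ type: "actions", items }] } });
// ["Buttons per message: 6 exceeds 5"]
```

Returning every violation instead of throwing on the first one makes it easier to fix a card in a single pass.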

## Best Practices

### Button Design
✅ **DO**: Use clear, action-oriented labels
- "Approve Request"
- "View Details"
- "Cancel Order"

❌ **DON'T**: Use vague labels
- "OK"
- "Click Here"
- "Button"

### Color Usage
✅ **DO**: Use semantic colors
- Green (`#10b981`) for success
- Red (`#ef4444`) for errors/destructive actions
- Blue (`#3b82f6`) for info
- Orange (`#f59e0b`) for warnings

❌ **DON'T**: Use arbitrary colors that carry no meaning

### Field Formatting
✅ **DO**: Keep keys concise and values informative

```javascript
{ "key": "Status", "value": "Active" }
```

❌ **DON'T**: Use long, sentence-like keys

```javascript
{ "key": "The current status of the request", "value": "Active" }
```

## Testing Cards

Use the [Team Chat App Card Builder](https://appssdk.zoom.us/cardbuilder/) to:
- Preview card designs
- Test layouts
- Generate JSON

## Next Steps

- [Chatbot Setup](../examples/chatbot-setup.md) - Build your first bot
- [Button Actions](../examples/button-actions.md) - Handle button clicks
- [Webhook Events](webhook-events.md) - Understand webhook payloads

## Resources

- [Official Card Components](https://developers.zoom.us/docs/team-chat/customizing-messages/)
- [App Card Builder](https://appssdk.zoom.us/cardbuilder/)
- [Sample Chatbots](https://github.com/zoom?q=chatbot)
