# Rate Limits

Rate limits vary by endpoint and account. If you get throttled (HTTP `429 Too Many Requests`):

- retry with exponential backoff, increasing the wait after each throttled attempt
- batch work where possible so the same job takes fewer requests
- cache list results instead of calling list endpoints repeatedly
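
The steps above can be sketched as three small helpers: a retry wrapper (exponential backoff, with random jitter added here as a design choice), a batching generator, and a time-to-live cache for list results. This is a minimal sketch. `RateLimited`, `with_backoff`, `batches`, `TTLCache`, and `fake_list_channels` are hypothetical names rather than Zoom APIs, and the attempt count, delays, TTL, and batch size are assumed values, not documented limits.

```python
import random
import time


class RateLimited(Exception):
    """Hypothetical error: raise it when a response comes back throttled."""


def with_backoff(call, max_attempts=5, base=1.0, cap=30.0, sleep=time.sleep):
    """Run call(), retrying on RateLimited. Defaults are assumptions."""
    for attempt in range(max_attempts):
        try:
            return call()
        except RateLimited:
            if attempt == max_attempts - 1:
                raise  # out of attempts: let the caller handle it
            # The ceiling doubles each attempt (up to cap); wait a random
            # time below it so parallel clients do not retry in lockstep.
            sleep(random.uniform(0, min(cap, base * 2 ** attempt)))


def batches(items, size):
    """Yield consecutive slices of at most `size` items (size is assumed)."""
    for start in range(0, len(items), size):
        yield items[start:start + size]


class TTLCache:
    """Hypothetical cache: reuse a fetched value for `ttl` seconds."""

    def __init__(self, ttl=60.0, clock=time.monotonic):
        self._ttl = ttl
        self._clock = clock
        self._entries = {}  # key -> (time stored, value)

    def get(self, key, fetch):
        entry = self._entries.get(key)
        if entry is not None and self._clock() - entry[0] < self._ttl:
            return entry[1]  # still fresh: no request is made
        value = fetch()
        self._entries[key] = (self._clock(), value)
        return value


request_count = 0


def fake_list_channels():
    """Hypothetical stand-in for a list request, throttled on its first two calls."""
    global request_count
    request_count += 1
    if request_count <= 2:
        raise RateLimited()
    return ["general", "support", "releases"]


delays = []  # record the waits instead of sleeping, to keep the demo instant
cache = TTLCache(ttl=60.0)


def load_channels():
    return with_backoff(fake_list_channels, sleep=delays.append)


first = cache.get("channels", load_channels)   # two throttled tries, then success
second = cache.get("channels", load_channels)  # served from the cache
print(request_count)            # 3
print(list(batches(first, 2)))  # [['general', 'support'], ['releases']]
```

The cache wraps the retry logic, so only a cache miss spends requests. Batching reduces the request count only when an endpoint accepts several items per call, so check that per endpoint.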

