# Sample Comparison

Use this quick matrix to choose the right Team Chat or chatbot sample shape before building your own integration.

| Sample shape | Best when | Strengths | Watch-outs |
|--------------|-----------|-----------|------------|
| Minimal webhook bot | You want to validate event flow quickly | Fastest setup; signature verification is easy to review | State is usually in-memory only, so it is lost on restart |
| Full chatbot sample | You need slash commands, cards, and bot responses together | Shows end-to-end chat lifecycle | More moving parts than a simple receiver |
| LLM-enhanced bot | You want summarization or assistant behavior | Good reference for prompt assembly and response shaping | Requires stricter latency and fallback design |
| Multi-language sample | You need parity across runtimes | Useful for comparing auth and verification patterns | Feature coverage often drifts between languages |
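
The latency and fallback watch-out for an LLM-enhanced bot usually comes down to bounding the model call and always having something to send back. This is a minimal sketch of that pattern. The `generate` callable, the two-second budget, the fallback text, and the function name are hypothetical and are not taken from any sample.

```python
import asyncio
import logging
from typing import Awaitable, Callable

logger = logging.getLogger(__name__)

# Hypothetical values: tune them to your own latency budget and tone.
LLM_TIMEOUT_SECONDS = 2.0
FALLBACK_REPLY = "Sorry, I could not answer in time. Please try again."


async def reply_with_fallback(
    prompt: str,
    generate: Callable[[str], Awaitable[str]],  # hypothetical LLM client call
    timeout: float = LLM_TIMEOUT_SECONDS,
) -> str:
    """Return the model's reply, or the fallback text if the call fails."""
    try:
        # wait_for cancels the model call once the timeout expires.
        text = await asyncio.wait_for(generate(prompt), timeout)
    except asyncio.TimeoutError:
        logger.warning("LLM call exceeded %.2fs", timeout)
        return FALLBACK_REPLY
    except Exception:
        logger.exception("LLM call failed")
        return FALLBACK_REPLY
    # Treat a blank completion as a failure instead of posting an empty message.
    return text.strip() or FALLBACK_REPLY
```

Passing the model call in as an argument keeps the timeout, error, and empty-reply paths testable with stub coroutines.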

## What to Compare

- OAuth flow type and token handling
- Webhook signature verification approach
- Message card rendering support
- Persistence model: in-memory, file, or database
- Local development strategy: tunnel, mock events, or replay fixtures
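
Signature verification and replay fixtures are easier to compare across samples with a baseline in hand. This is a minimal sketch, assuming an HMAC-SHA256 signature over `v0:{timestamp}:{raw body}`, sent in the `x-zm-signature` header with a timestamp in seconds in `x-zm-request-timestamp`; confirm these details against the current Zoom webhook documentation. The function names and the five-minute freshness window are hypothetical.

```python
import hashlib
import hmac
import time
from typing import Dict, Mapping, Optional

# Hypothetical freshness window that limits replay of captured requests.
MAX_AGE_SECONDS = 300


def sign(secret: str, timestamp: str, raw_body: bytes) -> str:
    """Compute the signature (assumed format: v0=<hex HMAC-SHA256>)."""
    message = b"v0:" + timestamp.encode() + b":" + raw_body
    return "v0=" + hmac.new(secret.encode(), message, hashlib.sha256).hexdigest()


def verify(
    secret: str,
    headers: Mapping[str, str],  # assumes header names are already lowercased
    raw_body: bytes,
    now: Optional[float] = None,
) -> bool:
    """Accept a request only if it is fresh and its signature matches."""
    # Assumed header names; check them against the Zoom documentation.
    timestamp = headers.get("x-zm-request-timestamp", "")
    received = headers.get("x-zm-signature", "")
    try:
        sent_at = int(timestamp)  # assumed to be Unix time in seconds
    except ValueError:
        return False
    current = time.time() if now is None else now
    if abs(current - sent_at) > MAX_AGE_SECONDS:
        return False
    expected = sign(secret, timestamp, raw_body)
    # compare_digest is designed to resist timing analysis.
    return hmac.compare_digest(expected.encode(), received.encode())


def fixture_headers(secret: str, raw_body: bytes) -> Dict[str, str]:
    """Sign a saved payload with the current time for local replay."""
    timestamp = str(int(time.time()))
    return {
        "x-zm-request-timestamp": timestamp,
        "x-zm-signature": sign(secret, timestamp, raw_body),
    }
```

When reviewing a sample, check whether it signs the raw request bytes (re-serialized JSON can differ from what was sent), uses a constant-time comparison, and rejects stale timestamps. Re-signing fixtures with a local test secret lets you replay events without disabling verification.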
