# Sample Applications Analysis

Overview of 10 official Zoom Team Chat sample applications, with a detailed analysis of the first five and the patterns and best practices they share.

## Sample Overview

| Sample | Language | Complexity | Best For |
|--------|----------|------------|----------|
| [chatbot-nodejs-quickstart](https://github.com/zoom/chatbot-nodejs-quickstart) | Node.js | ⭐ Beginner | **Start here** - Tutorial series |
| [zoom-chatbot-claude-sample](https://github.com/zoom/zoom-chatbot-claude-sample) | Node.js | ⭐⭐ Intermediate | LLM integration pattern |
| [unsplash-chatbot](https://github.com/zoom/unsplash-chatbot) | Node.js | ⭐⭐ Intermediate | API integration + database |
| [zoom-erp-chatbot-sample](https://github.com/zoom/zoom-erp-chatbot-sample) | Node.js | ⭐⭐⭐ Advanced | Enterprise integration |
| [task-manager-sample](https://github.com/zoom/task-manager-sample) | Node.js | ⭐⭐⭐ Advanced | Full CRUD application |
| [zoom-cohere-chatbot-sample](https://github.com/zoom/zoom-cohere-chatbot-sample) | Node.js | ⭐⭐ Intermediate | Cohere LLM integration |
| [zoom-cerebras-chatbot-sample](https://github.com/zoom/zoom-cerebras-chatbot-sample) | Node.js | ⭐⭐ Intermediate | Cerebras LLM integration |
| [zoom-team-chat-shortcut-sample](https://github.com/zoom/zoom-team-chat-shortcut-sample) | Node.js | ⭐⭐ Intermediate | Shortcuts and UI elements |
| [zoom-teams-chat-snowflake-sample](https://github.com/zoom/zoom-teams-chat-snowflake-sample) | Node.js | ⭐⭐⭐ Advanced | Snowflake data integration |
| [rivet-javascript-sample](https://github.com/zoom/rivet-javascript-sample) | Node.js | ⭐⭐ Intermediate | Rivet SDK usage |

## 1. chatbot-nodejs-quickstart

**Repository**: https://github.com/zoom/chatbot-nodejs-quickstart

**Description**: Official nine-episode tutorial series that runs from setup to advanced features.

**Key Features**:
- Setup & Send Messages
- Handle Events
- Slash Commands
- Markdown & Emojis
- Reactions & Interactive Messages
- Threaded Replies
- Search Messages via API
- Scheduling Messages
- Zoom Workplace App Integration

**Project Structure**:
```
chatbot-nodejs-quickstart/
├── routes/
│   ├── zoom-webhookHandler.js     # Webhook event handling
│   └── oauth-routes.js             # OAuth flow
├── utils/
│   ├── zoom-api.js                 # API helper functions
│   ├── zoom-chatbot-auth.js        # Token generation
│   └── validation.js               # Webhook signature verification
├── views/                          # EJS templates
├── server.js                       # Express app
└── .env.example                    # Environment variables
```

**Key Patterns**:

### Webhook Handler Pattern
```javascript
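async function handleZoomWebhook(req, res) {
  // The return value is ignored, so this call must throw on an invalid signature
  verifyZoomWebhookSignature(req);

  const { event, payload } = req.body;

  // Route each event type to its own handler
  switch (event) {
    case 'bot_notification':
      return handleBotNotification(payload, res);
    case 'interactive_message_actions':
      return handleButtonClick(payload, res);
    // ... more cases
    default:
      // Acknowledge unhandled events so the request does not hang
      return res.status(200).json({ success: true });
  }
}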
```

### Token Generation
```javascript
async function getChatbotToken() {
  const credentials = Buffer.from(
    `${CLIENT_ID}:${CLIENT_SECRET}`
  ).toString('base64');
  
  const response = await fetch('https://zoom.us/oauth/token', {
    method: 'POST',
    headers: { 'Authorization': `Basic ${credentials}` },
    body: 'grant_type=client_credentials'
  });
  
  return (await response.json()).access_token;
}
```
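
Requesting a token for every outgoing message costs an extra round trip. A minimal caching sketch follows, assuming the token response carries the standard OAuth 2.0 `expires_in` field (lifetime in seconds). `createTokenCache`, `fetchToken`, `now`, and the 60-second margin are hypothetical, not taken from the sample.

```javascript
// Hypothetical helper: reuse a token until shortly before it expires.
// Assumption: fetchToken() resolves to { access_token, expires_in } with expires_in in seconds.
function createTokenCache(fetchToken, now = Date.now, marginMs = 60000) {
  let token = null;
  let expiresAt = 0;

  return async function getToken() {
    // Refresh when there is no token yet or it is within marginMs of expiring
    if (token === null || now() >= expiresAt - marginMs) {
      const data = await fetchToken();
      token = data.access_token;
      expiresAt = now() + data.expires_in * 1000;
    }
    return token;
  };
}
```

Because the cache needs `expires_in`, `fetchToken` has to return the full JSON response rather than only `access_token`.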

**Best Practices**:
- ✅ Signature verification on all webhooks
- ✅ Environment variables for credentials
- ✅ Modular route structure
- ✅ Error handling with try/catch
- ✅ Immediate webhook response (200 status)

**Recommended For**: First-time chatbot developers

## 2. zoom-chatbot-claude-sample

**Repository**: https://github.com/zoom/zoom-chatbot-claude-sample

**Description**: AI-powered chatbot using Anthropic Claude for natural language responses.

**Key Features**:
- Claude API integration
- Conversation history tracking
- Streaming responses (optional)
- Context management

**LLM Integration Pattern**:
```javascript
case 'bot_notification': {
  const { toJid, cmd, accountId } = payload;
  
  // Call Claude API
  const response = await anthropic.messages.create({
    model: 'claude-sonnet-4-20250514',
    max_tokens: 1024,
    messages: [{ role: 'user', content: cmd }]
  });
  
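  // Assumes the first content block is a text block
  const llmResponse = response.content[0].text;

  // Send back to Zoom
  await sendChatbotMessage(toJid, accountId, {
    body: [{ type: 'message', text: llmResponse }]
  });
  break; // Prevent fall-through into the next case
}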
```

**Conversation History Pattern**:
```javascript
const conversationHistory = new Map();

function addToHistory(userId, role, content) {
  if (!conversationHistory.has(userId)) {
    conversationHistory.set(userId, []);
  }
  conversationHistory.get(userId).push({ role, content });
}

// In bot_notification handler
const history = conversationHistory.get(userId) || [];
const response = await anthropic.messages.create({
  model: 'claude-sonnet-4-20250514',
  messages: history
});
```
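
The stored history grows with every turn, so context management usually means capping what gets sent. One possible sketch is below, assuming a simple message-count limit (not token counting) and that the trimmed conversation should open with a `user` turn. `trimHistory` and `maxMessages` are hypothetical names.

```javascript
// Hypothetical helper: keep at most the last maxMessages entries.
// Assumption: the trimmed list should start on a 'user' turn.
function trimHistory(history, maxMessages) {
  const recent = history.slice(Math.max(0, history.length - maxMessages));

  // Drop any leading assistant turns left over from the cut
  const firstUser = recent.findIndex((message) => message.role === 'user');
  return firstUser === -1 ? [] : recent.slice(firstUser);
}
```

The result would be passed as `messages`, for example `trimHistory(conversationHistory.get(userId), 20)`.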

**Environment Variables**:
```bash
ANTHROPIC_API_KEY=your_api_key_here
ZOOM_CLIENT_ID=...
ZOOM_CLIENT_SECRET=...
ZOOM_BOT_JID=...
```

**Recommended For**: Building AI assistants

## 3. unsplash-chatbot

**Repository**: https://github.com/zoom/unsplash-chatbot

**Description**: Image search bot that combines the Unsplash API with database storage.

**Key Features**:
- Third-party API integration (Unsplash)
- Database persistence (SQLite/PostgreSQL)
- Image search and display
- User preference storage

**Database Schema**:
```sql
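-- SQLite syntax. On PostgreSQL, use SERIAL (or an identity column) for
-- auto-incrementing ids and TIMESTAMP instead of DATETIME.
CREATE TABLE users (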
  id INTEGER PRIMARY KEY,
  zoom_user_id TEXT UNIQUE,
  preferences TEXT
);

CREATE TABLE searches (
  id INTEGER PRIMARY KEY,
  user_id INTEGER,
  query TEXT,
  timestamp DATETIME DEFAULT CURRENT_TIMESTAMP,
  FOREIGN KEY (user_id) REFERENCES users(id)
);
```

**Image Display Pattern**:
```javascript
// imageData is a single photo object returned by the Unsplash API
const message = {
  "content": {
    "head": { "text": "Image Results" },
    "body": [
      {
        "type": "attachments",
        "img_url": imageData.urls.regular,
        "resource_url": imageData.links.html,
        "information": {
          "title": { "text": imageData.description },
          "description": { "text": `Photo by ${imageData.user.name}` }
        }
      }
    ]
  }
};
```
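
A search usually returns several photos, so the same attachment shape can be produced once per result. The sketch below reuses the fields from the pattern above; `buildImageMessage`, the limit of three results, and the `'Untitled'` fallback (for photos that have no description) are assumptions rather than the sample's code.

```javascript
// Hypothetical helper: one attachment per photo, using the shape shown above.
// Assumptions: at most `limit` photos are shown, and description may be empty.
function buildImageMessage(photos, limit = 3) {
  return {
    content: {
      head: { text: 'Image Results' },
      body: photos.slice(0, limit).map((photo) => ({
        type: 'attachments',
        img_url: photo.urls.regular,
        resource_url: photo.links.html,
        information: {
          // Fall back to a placeholder so the title is never null
          title: { text: photo.description || 'Untitled' },
          description: { text: `Photo by ${photo.user.name}` }
        }
      }))
    }
  };
}
```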

**Best Practices**:
- ✅ API rate limiting handling
- ✅ Error handling for external APIs
- ✅ Database connection pooling
- ✅ User data privacy
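
Rate-limit handling can be sketched as a retry with exponential backoff. This is one common technique, not necessarily the one the sample uses. It assumes the provider signals throttling with HTTP 429, which should be checked against each API's documentation; `withBackoff` and its default values are hypothetical.

```javascript
const sleep = (ms) => new Promise((resolve) => setTimeout(resolve, ms));

// Hypothetical helper: retry a request while it reports a rate limit.
// Assumption: a throttled response has status 429 (providers may differ).
async function withBackoff(request, { retries = 3, baseDelayMs = 500, wait = sleep } = {}) {
  for (let attempt = 0; ; attempt++) {
    const response = await request();

    // Return on any non-throttled response, or once retries are used up
    if (response.status !== 429 || attempt >= retries) {
      return response;
    }

    // Double the delay after each throttled attempt
    await wait(baseDelayMs * 2 ** attempt);
  }
}
```

A call would look like `await withBackoff(() => fetch(url))`; the caller still checks `response.ok`, since the last response may remain throttled.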

**Recommended For**: External API integration patterns

## 4. zoom-erp-chatbot-sample

**Repository**: https://github.com/zoom/zoom-erp-chatbot-sample

**Description**: Enterprise Resource Planning (ERP) integration with scheduled alerts.

**Key Features**:
- Oracle ERP API integration
- Scheduled notifications (cron)
- Approval workflows
- Threaded conversations

**Scheduled Alerts Pattern**:
```javascript
const cron = require('node-cron');

// Daily report at 9:00 AM in the server's local time zone
cron.schedule('0 9 * * *', async () => {
  const report = await getERPReport();
  
  await sendChatbotMessage(channelJid, accountId, {
    head: { "text": "Daily ERP Report" },
    body: [
      { "type": "fields", "items": report.fields },
      {
        "type": "actions",
        "items": [
          { "text": "View Details", "value": "view_report" }
        ]
      }
    ]
  });
});
```

**Approval Workflow Pattern**:
```javascript
// Send approval request: each button value encodes the decision and the expense ID
await sendChatbotMessage(toJid, accountId, {
  "head": { "text": "Expense Approval Required" },
  "body": [
    { "type": "fields", "items": expenseFields },
    {
      "type": "actions",
      "items": [
        { "text": "Approve", "value": `approve_${expenseId}`, "style": "Primary" },
        { "text": "Reject", "value": `reject_${expenseId}`, "style": "Danger" }
      ]
    }
  ]
});

// Handle button click (inside the webhook handler's switch statement)
case 'interactive_message_actions': {
  const action = payload.actionItem.value;
  // Assumes expenseId contains no underscore
  const [decision, expenseId] = action.split('_');

  await updateERPStatus(expenseId, decision);
  await sendConfirmation(payload.toJid, decision);
  break;
}
```
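
Splitting on every underscore truncates any expense ID that itself contains one. A more defensive parser might split only at the first underscore and accept only the two decisions the buttons emit. `parseDecision` is a hypothetical helper, and returning `null` for unrecognized values is an assumed convention.

```javascript
// The two prefixes used by the Approve and Reject buttons
const DECISIONS = new Set(['approve', 'reject']);

// Hypothetical helper: parse "<decision>_<expenseId>".
// Assumption: malformed or unknown values yield null.
function parseDecision(value) {
  const separator = value.indexOf('_');
  if (separator === -1) return null;

  // Split at the first underscore only, so the ID keeps any later ones
  const decision = value.slice(0, separator);
  const expenseId = value.slice(separator + 1);

  if (!DECISIONS.has(decision) || expenseId === '') return null;
  return { decision, expenseId };
}
```

Checking for `null` before calling `updateERPStatus` keeps unrelated button values from reaching the ERP system.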

**Recommended For**: Enterprise integrations, workflows

## 5. task-manager-sample

**Repository**: https://github.com/zoom/task-manager-sample

**Description**: Full-featured task management application with CRUD operations.

**Key Features**:
- Create, read, update, delete tasks
- Task assignment
- Due date tracking
- Status management
- Persistent storage

**CRUD Pattern**:
```javascript
// Inside the webhook handler's switch statement
case 'bot_notification': {
  const { toJid, accountId, cmd } = payload;

  // CREATE
  if (cmd.startsWith('create task')) {
    const taskData = parseTaskCommand(cmd);
    const task = await db.createTask(taskData);
    await sendTaskCreatedMessage(toJid, accountId, task);
  }
  break;
}

// READ, UPDATE, and DELETE arrive as the same event, so they share one case
case 'interactive_message_actions': {
  const { toJid, accountId, actionItem } = payload;
  // Values look like "<verb>_task_<id>"; assumes the ID contains no underscore
  const taskId = actionItem.value.split('_')[2];

  if (actionItem.value.startsWith('view_task')) {
    // READ
    const task = await db.getTask(taskId);
    await sendTaskDetails(toJid, accountId, task);
  } else if (actionItem.value.startsWith('complete_task')) {
    // UPDATE
    await db.updateTaskStatus(taskId, 'completed');
    await sendStatusUpdate(toJid, accountId, taskId);
  } else if (actionItem.value.startsWith('delete_task')) {
    // DELETE
    await db.deleteTask(taskId);
    await sendDeletionConfirmation(toJid, accountId, taskId);
  }
  break;
}
```
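
The CREATE branch relies on `parseTaskCommand`, whose body is not shown. A minimal sketch covering assignment and due dates could look like this. The command grammar (`create task <title> [@assignee] [due YYYY-MM-DD]`) and the returned field names are assumptions for illustration, not the sample's actual syntax.

```javascript
// Assumed grammar: create task <title> [@assignee] [due YYYY-MM-DD]
const TASK_COMMAND = /^create task\s+(.+?)(?:\s+@(\S+))?(?:\s+due\s+(\d{4}-\d{2}-\d{2}))?$/i;

// Hypothetical implementation; field names are illustrative.
function parseTaskCommand(cmd) {
  const match = TASK_COMMAND.exec(cmd.trim());
  if (!match) return null; // No title was supplied

  const [, title, assignee, dueDate] = match;
  return {
    title,
    assignee: assignee ?? null, // Optional groups are undefined when absent
    dueDate: dueDate ?? null
  };
}
```

With this version the caller should handle a `null` result (for example, by replying with usage help) before calling `db.createTask`.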

**Recommended For**: Full application architecture

## Common Patterns Across Samples

### 1. Environment Variable Management

All samples use `.env` files with a similar structure:

```bash
# Authentication
ZOOM_CLIENT_ID=
ZOOM_CLIENT_SECRET=
ZOOM_BOT_JID=
ZOOM_VERIFICATION_TOKEN=
ZOOM_ACCOUNT_ID=

# Third-party APIs (if applicable)
ANTHROPIC_API_KEY=
UNSPLASH_ACCESS_KEY=

# Server
PORT=4000
NODE_ENV=development
```
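
Checking these values at startup turns a missing credential into a clear error instead of a failed API call later. A minimal sketch follows, assuming all five authentication variables are mandatory (a given bot may need fewer); `loadConfig` and the returned property names are hypothetical.

```javascript
// Assumption: every authentication variable listed above is required.
const REQUIRED_VARS = [
  'ZOOM_CLIENT_ID',
  'ZOOM_CLIENT_SECRET',
  'ZOOM_BOT_JID',
  'ZOOM_VERIFICATION_TOKEN',
  'ZOOM_ACCOUNT_ID'
];

// Hypothetical helper: fail fast and report every missing name at once.
function loadConfig(env = process.env) {
  const missing = REQUIRED_VARS.filter((name) => !env[name]);
  if (missing.length > 0) {
    throw new Error(`Missing environment variables: ${missing.join(', ')}`);
  }

  return {
    clientId: env.ZOOM_CLIENT_ID,
    clientSecret: env.ZOOM_CLIENT_SECRET,
    botJid: env.ZOOM_BOT_JID,
    verificationToken: env.ZOOM_VERIFICATION_TOKEN,
    accountId: env.ZOOM_ACCOUNT_ID,
    port: Number(env.PORT || 4000) // Environment values are strings
  };
}
```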

### 2. Project Structure

Common folder organization:

```
sample-app/
├── routes/
│   ├── webhook.js           # Webhook handlers
│   └── oauth.js             # OAuth flows (if needed)
├── utils/
│   ├── zoom-api.js          # Zoom API wrappers
│   ├── auth.js              # Token management
│   └── validation.js        # Input validation
├── models/                  # Database models (if applicable)
├── views/                   # Frontend templates (if applicable)
├── server.js                # Express app
├── .env.example
└── package.json
```

### 3. Webhook Verification

All samples verify webhook signatures:

```javascript
function verifyWebhook(req) {
  const signature = req.headers['x-zm-signature'];
  const timestamp = req.headers['x-zm-request-timestamp'];
  const message = `v0:${timestamp}:${JSON.stringify(req.body)}`;
  
  const hash = crypto.createHmac('sha256', SECRET_TOKEN)
    .update(message)
    .digest('hex');
  
  return signature === `v0=${hash}`;
}
```
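
To exercise `verifyWebhook` locally without waiting for Zoom, the same formula can be run from the sender's side. This sketch builds a request-like object signed with the `v0:{timestamp}:{body}` message format above; `buildSignedRequest` is a hypothetical test helper, and any secret or timestamp passed to it is made up.

```javascript
const crypto = require('crypto');

// Hypothetical test helper: produce the headers a signed webhook would carry.
function buildSignedRequest(body, secretToken, timestamp) {
  // Same message format the verifier reconstructs
  const message = `v0:${timestamp}:${JSON.stringify(body)}`;
  const hash = crypto.createHmac('sha256', secretToken)
    .update(message)
    .digest('hex');

  return {
    headers: {
      'x-zm-request-timestamp': String(timestamp),
      'x-zm-signature': `v0=${hash}`
    },
    body
  };
}
```

A request built with the same secret should pass verification, and changing the body, timestamp, or secret afterwards should make it fail.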

### 4. Error Handling

Consistent error handling pattern:

```javascript
app.post('/webhook', async (req, res) => {
  try {
    verifyWebhook(req);
    await handleWebhook(req.body);
    res.status(200).json({ success: true });
  } catch (error) {
    console.error('Webhook error:', error);
    
    if (error.message.includes('signature')) {
      return res.status(401).json({ error: 'Invalid signature' });
    }
    
    res.status(500).json({ error: 'Internal server error' });
  }
});
```

### 5. Async Webhook Processing

Acknowledge the webhook immediately, then do the slower work asynchronously:

```javascript
app.post('/webhook', (req, res) => {
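  // Reject forged requests before acknowledging or processing them
  if (!verifyWebhook(req)) {
    return res.status(401).json({ error: 'Invalid signature' });
  }

  // Respond immediately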
  res.status(200).json({ success: true });
  
  // Process asynchronously
  processWebhookAsync(req.body).catch(error => {
    console.error('Async processing error:', error);
  });
});
```

## Architecture Lessons

### Chatbot Lifecycle

Common lifecycle across all samples:

```
1. User Action (slash command, button click, message)
   ↓
2. Zoom sends webhook to Bot Endpoint URL
   ↓
3. Server verifies signature
   ↓
4. Server responds 200 (immediately)
   ↓
5. Server processes request (async)
   ↓
6. Server calls external APIs if needed
   ↓
7. Server sends chatbot message back to Zoom
```
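
Steps 3 through 7 can be sketched as a single Express-style handler. The dependencies are injected so the ordering is easy to test; `createWebhookHandler`, `verify`, `processEvent`, `sendMessage`, and `logError` are hypothetical names, not functions from the samples.

```javascript
// Hypothetical factory: all dependencies are supplied by the caller.
// Assumption: processEvent resolves to a reply, or a falsy value when none is needed.
function createWebhookHandler({ verify, processEvent, sendMessage, logError = console.error }) {
  return async function handler(req, res) {
    // Step 3: verify the signature
    if (!verify(req)) {
      res.status(401).json({ error: 'Invalid signature' });
      return;
    }

    // Step 4: acknowledge before any slow work starts
    res.status(200).json({ success: true });

    try {
      // Steps 5 and 6: process the event, calling external APIs if needed
      const reply = await processEvent(req.body);

      // Step 7: send the chatbot message back to Zoom
      if (reply) await sendMessage(reply);
    } catch (error) {
      // The response is already sent, so failures can only be logged
      logError(error);
    }
  };
}
```

The handler would be mounted with `app.post('/webhook', createWebhookHandler({ ... }))`.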

### State Management

- **Simple bots**: In-memory state (Map/Object)
- **Production bots**: Database (PostgreSQL, MongoDB, Redis)

```javascript
// Simple (development)
const userState = new Map();

// Production
const userState = {
  async get(userId) {
    return await db.query('SELECT * FROM user_state WHERE user_id = $1', [userId]);
  },
  async set(userId, state) {
    return await db.query('INSERT INTO user_state (user_id, state) VALUES ($1, $2) ON CONFLICT (user_id) DO UPDATE SET state = $2', [userId, state]);
  }
};
```
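
A plain `Map` is synchronous and hands back shared references, while the database version is asynchronous and returns fresh copies. One way to keep development behavior closer to production is an in-memory store with the same async `get`/`set` interface. `createMemoryStateStore` is a hypothetical helper, and it assumes state values are JSON-serializable.

```javascript
// Hypothetical in-memory store with the same async get/set shape as the database version.
// Assumption: state values are JSON-serializable.
function createMemoryStateStore() {
  const entries = new Map();

  return {
    async get(userId) {
      const stored = entries.get(userId);
      // Parse on read so callers receive a fresh copy
      return stored === undefined ? undefined : JSON.parse(stored);
    },
    async set(userId, state) {
      // Serialize on write so later mutations do not leak into the store
      entries.set(userId, JSON.stringify(state));
    }
  };
}
```

Handlers written against `await store.get(...)` and `await store.set(...)` should then need little or no change when the backing store is swapped.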

## Deprecation Notes

Some samples may still use the outdated patterns below. Each one is followed by its recommended replacement:

### ❌ Old Pattern (Don't Use)
```javascript
// Hardcoded credentials
const CLIENT_ID = 'abc123';
```

### ✅ New Pattern (Use This)
```javascript
// Environment variables
const CLIENT_ID = process.env.ZOOM_CLIENT_ID;
```

### ❌ Old Pattern (Don't Use)
```javascript
// Responding only after the work finishes (the webhook may time out)
app.post('/webhook', async (req, res) => {
  await longRunningProcess();
  res.status(200).json({ success: true });
});
```

### ✅ New Pattern (Use This)
```javascript
// Acknowledge first, then process asynchronously (signature check omitted for brevity)
app.post('/webhook', (req, res) => {
  res.status(200).json({ success: true });
  longRunningProcess().catch(console.error);
});
```

## Sample Selection Guide

### Choose chatbot-nodejs-quickstart if:
- You're new to Zoom chatbots
- You want a tutorial series
- You need step-by-step guidance

### Choose zoom-chatbot-claude-sample if:
- You want to integrate an LLM
- You need conversational AI
- You want to see LLM integration patterns

### Choose unsplash-chatbot if:
- You need to integrate external APIs
- You want database patterns
- You need user preference storage

### Choose zoom-erp-chatbot-sample if:
- You're building enterprise integrations
- You need scheduled notifications
- You want approval workflows

### Choose task-manager-sample if:
- You want a full CRUD application
- You need complex state management
- You want to see production architecture

## Next Steps

- [Chatbot Setup Example](../examples/chatbot-setup.md) - Build your own using these patterns
- [LLM Integration Example](../examples/llm-integration.md) - Integrate Claude/GPT
- [Button Actions Example](../examples/button-actions.md) - Handle interactive components
- [Sample Comparison](sample-comparison.md) - Compare common sample shapes before choosing a baseline

## Resources

- [Official Samples GitHub Org](https://github.com/zoom?q=chatbot)
- [Chatbot Documentation](https://developers.zoom.us/docs/team-chat/chatbot/extend/)
- [Developer Forum](https://devforum.zoom.us/)
