# Scopes Reference (Common)

## Team Chat API

Common scopes include:

- `chat_message:write`
- `chat_channel:read`

## Chatbot API

The Chatbot feature authenticates with bot credentials. A typical setup enables the feature on the app and then calls the Chatbot API with the bot token.
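
The sketch below shows one way a bot token request could be built. It assumes the bot token comes from an OAuth 2.0 client credentials grant against `https://zoom.us/oauth/token`, with the app's client ID and secret sent as HTTP Basic auth. The URL, grant type, and credential scheme are assumptions to check against the current Zoom documentation, and `build_bot_token_request` is a hypothetical helper name.

```python
import base64
import urllib.parse
import urllib.request

# Assumption: the token endpoint URL; confirm against current Zoom docs.
TOKEN_URL = "https://zoom.us/oauth/token"


def build_bot_token_request(client_id: str, client_secret: str) -> urllib.request.Request:
    """Hypothetical helper: build (but do not send) a bot token request."""
    # HTTP Basic auth value: base64 of "client_id:client_secret".
    credentials = base64.b64encode(f"{client_id}:{client_secret}".encode()).decode()
    # Assumption: the bot token is issued via the client credentials grant.
    body = urllib.parse.urlencode({"grant_type": "client_credentials"}).encode()
    return urllib.request.Request(
        TOKEN_URL,
        data=body,
        headers={
            "Authorization": f"Basic {credentials}",
            "Content-Type": "application/x-www-form-urlencoded",
        },
        method="POST",
    )
```

The helper only builds the request, so it can be inspected without network access; passing the result to `urllib.request.urlopen` would send it.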

## Pitfall

After you add scopes to the app in Marketplace, users often need to reauthorize the app before the new scopes are granted.
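
One way to catch this early is to compare the scopes a token was granted with the scopes the app needs. This is a minimal sketch, assuming the token response carries a space-separated `scope` field as in standard OAuth 2.0. The `missing_scopes` helper and the sample response are hypothetical, and the required set simply reuses the Team Chat scopes listed in this file.

```python
# The Team Chat scopes listed in this reference.
REQUIRED_SCOPES = {"chat_message:write", "chat_channel:read"}


def missing_scopes(token_response: dict, required: set) -> list:
    """Hypothetical helper: list required scopes the token was not granted."""
    # Assumption: granted scopes arrive as one space-separated string.
    granted = set(token_response.get("scope", "").split())
    return sorted(required - granted)


# Hypothetical response for a token issued before a scope was added.
old_token = {"access_token": "example", "scope": "chat_channel:read"}

missing = missing_scopes(old_token, REQUIRED_SCOPES)
if missing:
    print("Reauthorization needed for:", ", ".join(missing))
```

A non-empty result is a signal to send the user back through the authorization flow instead of retrying the API call with the same token.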

