# Webhook Events (Chatbot API)

Common webhook event types you will handle:

- `bot_notification`: a user messages your bot or triggers a command
- `interactive_message_actions`: a user clicks a button
- `chat_message.submit`: a user submits a form
- `bot_installed`: the bot is added to an account
- `app_deauthorized`: the bot is removed or the app is deauthorized
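
One way to handle these events is a lookup table keyed by event type. This is a minimal sketch, assuming the body has top-level `event` and `payload` keys, the user's text is in `payload.cmd`, and the clicked button's value is in `payload.actionItem.value`. Check those field names against Zoom's payload reference. The `route` function, the handlers, and their return strings are hypothetical.

```python
from typing import Any, Callable

Payload = dict[str, Any]


# Hypothetical handlers: each returns a label in place of real bot logic.
def on_notification(payload: Payload) -> str:
    # Assumption: the user's text arrives in `cmd`.
    return f"command:{payload.get('cmd', '')}"


def on_action(payload: Payload) -> str:
    # Assumption: the clicked button is described by `actionItem.value`.
    item = payload.get("actionItem")
    value = item.get("value", "") if isinstance(item, dict) else ""
    return f"action:{value}"


# One entry per event type.
HANDLERS: dict[str, Callable[[Payload], str]] = {
    "bot_notification": on_notification,
    "interactive_message_actions": on_action,
    "chat_message.submit": lambda payload: "form_submitted",
    "bot_installed": lambda payload: "installed",
    "app_deauthorized": lambda payload: "deauthorized",
}


def route(body: Payload) -> str:
    """Dispatch a parsed webhook body; unknown events are ignored."""
    # Assumption: the envelope is {"event": ..., "payload": {...}}.
    event = body.get("event")
    handler = HANDLERS.get(event) if isinstance(event, str) else None
    if handler is None:
        return "ignored"
    payload = body.get("payload")
    # Fall back to an empty payload if it is missing or not an object.
    return handler(payload if isinstance(payload, dict) else {})
```

Ignoring unknown events, rather than raising, keeps the endpoint working if it receives an event type you have not implemented yet.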

## Handler Checklist

- Verify the request (per Zoom's verification guidance) before acting on it.
- Parse the payload as untrusted input: check types and required fields before use.
- Route by event type and, for interactive events, by action value.
- Respond quickly; move heavy work to an asynchronous job.
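
The checklist can be sketched as a single framework-neutral function that returns an HTTP status code. It assumes an HMAC-SHA256 signature over `v0:{timestamp}:{raw body}`, sent as `v0=<hex>` in `x-zm-signature`, with a timestamp in seconds in `x-zm-request-timestamp`. Confirm that scheme and the `actionItem.value` field against Zoom's current guidance. The function names, the 300-second window, the status codes, and the in-memory queue are hypothetical choices.

```python
import hashlib
import hmac
import json
import queue
import time

HANDLED_EVENTS = {
    "bot_notification",
    "interactive_message_actions",
    "chat_message.submit",
    "bot_installed",
    "app_deauthorized",
}
MAX_SKEW_SECONDS = 300  # hypothetical limit on request age
jobs: queue.Queue = queue.Queue()  # hypothetical stand-in for a real job queue


def sign(secret: str, timestamp: str, raw_body: bytes) -> str:
    # Assumption: the signed message is "v0:{timestamp}:{raw body}".
    message = b"v0:" + timestamp.encode() + b":" + raw_body
    return "v0=" + hmac.new(secret.encode(), message, hashlib.sha256).hexdigest()


def verify(secret: str, headers: dict, raw_body: bytes) -> bool:
    # Assumption: these header names, already lowercased by the caller.
    timestamp = headers.get("x-zm-request-timestamp", "")
    signature = headers.get("x-zm-signature", "")
    try:
        skew = abs(int(time.time()) - int(timestamp))
    except ValueError:
        return False
    if skew > MAX_SKEW_SECONDS:
        return False
    expected = sign(secret, timestamp, raw_body)
    # Constant-time comparison avoids leaking the signature through timing.
    return hmac.compare_digest(expected.encode(), signature.encode())


def handle(secret: str, headers: dict, raw_body: bytes) -> int:
    # 1. Verify before touching the payload.
    if not verify(secret, headers, raw_body):
        return 401

    # 2. Parse as untrusted input and check the expected shape.
    try:
        body = json.loads(raw_body)
    except ValueError:
        return 400
    if not isinstance(body, dict):
        return 400
    event, payload = body.get("event"), body.get("payload")
    if not isinstance(event, str) or not isinstance(payload, dict):
        return 400

    # 3. Route by event type and action value (assumed: `actionItem.value`).
    if event in HANDLED_EVENTS:
        item = payload.get("actionItem")
        action = item.get("value") if isinstance(item, dict) else None
        # 4. Defer the work; a separate worker would consume `jobs`.
        jobs.put((event, action, payload))

    return 200
```

The sketch signs the raw request bytes because parsing and re-serializing JSON can change whitespace or key order and break the comparison. An in-memory queue loses pending jobs on restart, so a durable queue is likely a better fit in production.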

