# Common Issues and Solutions

Quick diagnostics and solutions for Zoom Team Chat development.

## Authentication Issues

### "Invalid client_id or client_secret"

**Cause**: Incorrect credentials, or credentials from the wrong environment (Development vs Production)

**Solution**:
1. Verify that the credentials in `.env` match those in Zoom Marketplace
2. Check that you're using Development credentials (not Production) while testing
3. Regenerate the Client Secret if needed, then update `.env`

### "Get Bot Token" returns 404 or HTML page

**Cause**: Using wrong token endpoint.

**Fix**:
- Use `https://zoom.us/oauth/token` for token exchange.
- Do not use `https://zoom.us/oauth/token` for chatbot token requests.

Quick check:
```bash
curl -X POST https://zoom.us/oauth/token \
  -H "Authorization: Basic <base64(client_id:client_secret)>" \
  -H "Content-Type: application/x-www-form-urlencoded" \
  -d "grant_type=client_credentials"
```
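
The same check can live in code so that a wrong endpoint fails with a readable error instead of a JSON parse failure. This is a minimal sketch, assuming Node.js 18+ (global `fetch`); `requestChatbotToken` and its `fetchImpl` parameter are hypothetical names.

```javascript
const TOKEN_URL = 'https://zoom.us/oauth/token';

// Hypothetical helper; fetchImpl is injectable so it can be tested offline
async function requestChatbotToken(clientId, clientSecret, fetchImpl = fetch) {
  const basic = Buffer.from(`${clientId}:${clientSecret}`).toString('base64');
  const res = await fetchImpl(TOKEN_URL, {
    method: 'POST',
    headers: {
      Authorization: `Basic ${basic}`,
      'Content-Type': 'application/x-www-form-urlencoded'
    },
    body: 'grant_type=client_credentials'
  });

  // A non-JSON reply (such as an HTML page) points at a wrong URL
  const contentType = res.headers.get('content-type') || '';
  if (!contentType.includes('application/json')) {
    throw new Error(`Expected JSON, got "${contentType}" (HTTP ${res.status}); check the token URL`);
  }

  const data = await res.json();
  if (!res.ok) {
    throw new Error(`Token request failed (HTTP ${res.status}): ${JSON.stringify(data)}`);
  }
  return data.access_token;
}
```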

### "Token expired"

**Cause**: Access token has expired (1 hour for user tokens)

**Solution**:
```javascript
// Implement token refresh
if (error.message.includes('token expired')) {
  const newToken = await refreshAccessToken(refreshToken);
  // Retry request with new token
}
```
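
A fuller refresh-and-retry flow could look like the sketch below. It assumes Node.js 18+, the standard OAuth `refresh_token` grant, and that an expired token surfaces as HTTP 401 (checking the status rather than the message text). `refreshTokens`, `callWithRefresh`, and the `session` object are hypothetical.

```javascript
// Hypothetical helper: exchange a refresh token for a new token pair
async function refreshTokens(refreshToken, clientId, clientSecret, fetchImpl = fetch) {
  const basic = Buffer.from(`${clientId}:${clientSecret}`).toString('base64');
  const res = await fetchImpl('https://zoom.us/oauth/token', {
    method: 'POST',
    headers: {
      Authorization: `Basic ${basic}`,
      'Content-Type': 'application/x-www-form-urlencoded'
    },
    body: new URLSearchParams({
      grant_type: 'refresh_token',
      refresh_token: refreshToken
    }).toString()
  });
  if (!res.ok) {
    throw new Error(`Refresh failed (HTTP ${res.status}); the user may need to re-authorize`);
  }
  return res.json();
}

// Hypothetical helper: call the API, refresh once on 401, then retry once
async function callWithRefresh(session, callApi, refresh) {
  const res = await callApi(session.accessToken);
  if (res.status !== 401) return res;  // Assumption: 401 means the token expired

  const tokens = await refresh(session.refreshToken);
  session.accessToken = tokens.access_token;
  // Keep the newest refresh token if the response includes one
  session.refreshToken = tokens.refresh_token || session.refreshToken;
  return callApi(session.accessToken);
}
```

Persist the updated `session` after each refresh. Chatbot tokens from `client_credentials` have no refresh token, so request a new one instead.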

### "Scope not authorized"

**Cause**: A required scope is missing from the app configuration

**Solution**:
1. Go to Zoom Marketplace → Your App → Scopes
2. Add missing scope (e.g., `chat_message:write`)
3. Users must re-authorize the app
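
To confirm that re-authorization picked up the new scope, you can compare what the token was granted against what your code needs. The token response carries a `scope` string separated by spaces; `missingScopes` is a hypothetical helper.

```javascript
// Hypothetical helper: list required scopes the token was not granted
function missingScopes(grantedScope, required) {
  // Scopes are separated by spaces
  const granted = new Set((grantedScope || '').split(' ').filter(Boolean));
  return required.filter(scope => !granted.has(scope));
}
```

If `missingScopes(tokenResponse.scope, ['chat_message:write'])` returns a non-empty array, the token likely predates the scope change and the user needs to authorize again.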

## Webhook Issues

### "Cannot GET /webhook" (Browser)

**Expected Behavior**: This is NORMAL

**Explanation**: Webhooks are POST-only. Browsers send GET requests.

**Test properly**:
```bash
WEBHOOK_BASE_URL="http://YOUR_DEV_HOST:4000"

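# Use POST instead (this unsigned request may fail signature checks,
# but any reply other than 404 shows the route exists)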
curl -X POST "$WEBHOOK_BASE_URL/webhook" \
  -H "Content-Type: application/json" \
  -d '{"event":"test"}'
```

### "Invalid webhook signature"

**Cause**: Mismatch between your Secret Token and Zoom's

**Solution**:
1. Verify that `ZOOM_VERIFICATION_TOKEN` in `.env` holds the app's Secret Token
2. Compare it with the Secret Token in Zoom Marketplace → Features → Team Chat Subscriptions
3. Ensure the token has no extra spaces or characters

**Debug**:
```javascript
console.log('Expected token:', process.env.ZOOM_VERIFICATION_TOKEN);
console.log('Signature from Zoom:', req.headers['x-zm-signature']);
```
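
To check a signature, recompute it from the request and compare. The sketch below assumes Zoom's `v0` scheme: an HMAC-SHA256 of `v0:{timestamp}:{body}` keyed with the Secret Token, with the timestamp taken from the `x-zm-request-timestamp` header. `verifyZoomSignature` is a hypothetical name.

```javascript
const crypto = require('crypto');

// Hypothetical helper; rawBody is the request body exactly as received
function verifyZoomSignature(rawBody, headers, secretToken) {
  const timestamp = headers['x-zm-request-timestamp'];
  const received = headers['x-zm-signature'];
  if (!timestamp || !received) return false;

  // Assumption: signed message format is v0:{timestamp}:{body}
  const hash = crypto
    .createHmac('sha256', secretToken)
    .update(`v0:${timestamp}:${rawBody}`)
    .digest('hex');

  const expected = Buffer.from(`v0=${hash}`);
  const actual = Buffer.from(received);
  // timingSafeEqual throws on unequal lengths, so compare lengths first
  return expected.length === actual.length && crypto.timingSafeEqual(expected, actual);
}
```

Re-serializing a parsed body can change its bytes and break the match. With Express, you can keep the original via `express.json({ verify: (req, res, buf) => { req.rawBody = buf.toString('utf8'); } })`.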

### URL Validation Fails

**Cause**: Incorrect response format

**Correct response** (`encryptedToken` is the hex HMAC-SHA256 of `plainToken`, keyed with your Secret Token):
```javascript
{
  "plainToken": "xyz123",
  "encryptedToken": "hmac_sha256_hash"
}
```

**Incorrect**:
```javascript
{ "success": true }  // Wrong!
```
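
A minimal sketch of building that response, assuming the validation request arrives as an `endpoint.url_validation` event with the token at `payload.plainToken`; `buildValidationResponse` is a hypothetical helper.

```javascript
const crypto = require('crypto');

// Hypothetical helper: returns null for any event other than URL validation
function buildValidationResponse(body, secretToken) {
  // Assumption: event name and payload shape of the validation request
  if (body.event !== 'endpoint.url_validation') return null;

  const { plainToken } = body.payload;
  const encryptedToken = crypto
    .createHmac('sha256', secretToken)
    .update(plainToken)
    .digest('hex');

  // Echo plainToken unchanged alongside its hash
  return { plainToken, encryptedToken };
}
```

Call it near the top of the webhook handler and, when it returns an object, send that object with `res.status(200).json(...)`.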

### No Webhooks Received

**Checklist**:
- [ ] ngrok is running: `ngrok http 4000`
- [ ] Bot Endpoint URL in Zoom Marketplace matches ngrok URL
- [ ] Server is running: `node server.js`
- [ ] Slash command configured in Zoom Marketplace
- [ ] Bot installed in your account

**Test**:
```text
# In Zoom Team Chat, type:
/yourbot test

# Should see webhook in server logs
```

## Bot JID Issues

### "Bot JID not found"

**Cause**: Chatbot feature not enabled

**Solution**:
1. Go to Zoom Marketplace → Your App → Features
2. Toggle **Chatbot** ON
3. The Bot JID will appear in the **Bot Credentials** section

### "Bot JID appears but messages not sending"

**Cause**: Wrong Bot JID format or environment mismatch

**Solution**:
1. Verify format: `v1abc123xyz@xmpp.zoom.us`
2. Use Development Bot JID for testing
3. Check Account ID matches the bot's account
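
The format check can run at startup so a bad copy-paste is caught early. This sketch assumes the `@xmpp.zoom.us` domain shown above applies to your app; `checkBotJid` is a hypothetical helper and cannot tell a Development JID from a Production one.

```javascript
// Hypothetical helper: returns a problem description, or null if the format looks valid
function checkBotJid(jid) {
  if (!jid) return 'Bot JID is missing';
  if (jid !== jid.trim()) return 'Bot JID has leading or trailing whitespace';
  // Assumption: JIDs look like <id>@xmpp.zoom.us
  if (!/^[^@\s]+@xmpp\.zoom\.us$/.test(jid)) return 'Bot JID does not match <id>@xmpp.zoom.us';
  return null;
}
```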

## Message Sending Issues

### "Messages not appearing in Team Chat"

**Common causes**:

1. **Wrong `to_jid`**
   ```javascript
   // Use toJid from webhook payload
   await sendMessage(payload.toJid, accountId, content);
   ```

2. **Missing `account_id`**
   ```javascript
   // Required for chatbot messages
   {
     "account_id": process.env.ZOOM_ACCOUNT_ID,  // Don't forget!
     "robot_jid": process.env.ZOOM_BOT_JID,
     "to_jid": toJid
   }
   ```

3. **Incorrect content format**
   ```javascript
   // ❌ Wrong
   { "text": "Hello" }
   
   // ✅ Correct
   {
     "content": {
       "body": [
         { "type": "message", "text": "Hello" }
       ]
     }
   }
   ```
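
Building the request body in one place guards against all three causes at once. This is a minimal sketch using only the fields shown above (your app type may need more); `buildChatbotMessage` is a hypothetical helper.

```javascript
// Hypothetical helper: build a chatbot message body from a webhook payload
function buildChatbotMessage(payload, text, env = process.env) {
  const message = {
    account_id: env.ZOOM_ACCOUNT_ID,
    robot_jid: env.ZOOM_BOT_JID,
    to_jid: payload.toJid,  // Reply to where the event came from
    content: {
      body: [{ type: 'message', text }]
    }
  };

  // Fail with a clear error instead of sending an incomplete request
  for (const field of ['account_id', 'robot_jid', 'to_jid']) {
    if (!message[field]) throw new Error(`Missing ${field}`);
  }
  return message;
}
```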

### "Message truncated or garbled"

**Cause**: Special characters or exceeding 4096 char limit

**Solution**:
```javascript
function sanitizeMessage(message) {
  return message
    .trim()
    .replace(/[\x00-\x1F\x7F]/g, '')  // Remove control chars
    .substring(0, 4096);                // Enforce limit
}
```

## Button/Form Issues

### "Buttons not clickable"

**Cause**: Missing `value` field

**Incorrect**:
```javascript
{
  "type": "actions",
  "items": [
    { "text": "Click Me" }  // Missing value!
  ]
}
```

**Correct**:
```javascript
{
  "type": "actions",
  "items": [
    { "text": "Click Me", "value": "clicked" }
  ]
}
```

### "Button clicks not triggering webhooks"

**Checklist**:
- [ ] Webhook handler has `interactive_message_actions` case
- [ ] Bot Endpoint URL configured correctly
- [ ] Server responding with 200 status
- [ ] Webhook signature verification passing
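
The first and third checklist items can be sketched as an Express-style handler that acknowledges right away and then dispatches on the button's `value`. It assumes the clicked value arrives at `payload.actionItem.value` and that signature checks and URL validation run in earlier middleware; `createActionHandler` and the `actions` map are hypothetical.

```javascript
// Hypothetical helper; actions is a Map from button value to handler function
function createActionHandler(actions) {
  return async (req, res) => {
    const { event, payload } = req.body;
    res.sendStatus(200);  // Acknowledge before doing slow work

    if (event !== 'interactive_message_actions') return;

    // Assumption: the clicked button's value is at payload.actionItem.value
    const value = payload?.actionItem?.value;
    const action = actions.get(value);
    if (!action) {
      console.warn('No handler for button value:', value);
      return;
    }

    try {
      await action(payload);
    } catch (error) {
      // The response is already sent, so log the failure instead of rethrowing
      console.error('Button handler failed:', error.message);
    }
  };
}
```

For the "Click Me" button above, register it with `app.post('/webhook', createActionHandler(new Map([['clicked', onClicked]])))`, where `onClicked` is your own function.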

## ngrok Issues

### "ngrok session expired"

**Cause**: Free ngrok URLs expire after 2 hours

**Solutions**:
1. **Short-term**: Restart ngrok, update Bot Endpoint URL
2. **Long-term**: Use ngrok paid plan or deploy to production

### "ngrok URL changes every restart"

**Free plan behavior**: URL changes each time

**Solutions**:
1. Use ngrok auth token for persistent URLs (paid)
2. Use environment variable for flexibility:
   ```javascript
   const WEBHOOK_URL = process.env.WEBHOOK_URL || 'https://YOUR_PUBLIC_WEBHOOK_URL/webhook';
   ```

## Deployment Issues

### "Works locally but not in production"

**Common causes**:

1. **Environment variables not set**
   ```bash
   # Verify all vars exist
   echo $ZOOM_CLIENT_ID
   echo $ZOOM_CLIENT_SECRET
   echo $ZOOM_BOT_JID
   ```

2. **HTTP instead of HTTPS**
   - Production MUST use HTTPS
   - Zoom rejects HTTP endpoints

3. **Port binding issues**
   ```javascript
   // Use PORT from environment
   const PORT = process.env.PORT || 4000;
   ```

4. **Credentials exist, but the wrong `.env` file is loaded**
   - If your app keeps per-mode env files (for example `project/team-chat-api/.env` and `project/chatbot-api/.env`), make sure the runtime loads those files explicitly.
   - Verify loaded config via a health/config endpoint before debugging OAuth logic.
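
For the last cause, a small sketch can pick the env file explicitly and report what was loaded without exposing secrets. It assumes the two per-mode folders named above; `envPathFor`, `configStatus`, and the `/health/config` route are hypothetical.

```javascript
const path = require('path');

// Assumption: one folder per mode, each with its own .env file
const MODES = ['team-chat-api', 'chatbot-api'];
const REQUIRED = ['ZOOM_CLIENT_ID', 'ZOOM_CLIENT_SECRET', 'ZOOM_BOT_JID'];

// Hypothetical helper: resolve the .env path instead of relying on the working directory
function envPathFor(projectRoot, mode) {
  if (!MODES.includes(mode)) throw new Error(`Unknown mode: ${mode}`);
  return path.join(projectRoot, mode, '.env');
}

// Hypothetical helper: report presence only, never values
function configStatus(env = process.env) {
  return Object.fromEntries(REQUIRED.map(key => [key, Boolean(env[key])]));
}
```

Load the file with `require('dotenv').config({ path: envPathFor(__dirname, 'chatbot-api') })` and expose the check with `app.get('/health/config', (req, res) => res.json(configStatus()))`. By default, dotenv does not override variables that are already set, so stale shell values can still win.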

### `404` on `/team-chat/api/channel/*`

**Cause**: Route mismatch between the old and new demo structures.

**Fix**:
- New pages should use:
  - `/team-chat/user-demo`
  - `/team-chat/bot-demo`
- Keep compatibility routes in the backend if an older UI still calls:
  - `/api/channel/list`
  - `/api/channel/messages`
  - `/api/channel/message`

### Browser shows `ERR_BLOCKED_BY_CLIENT`

**Cause**: A browser extension, ad blocker, or privacy filter blocked the request.

**What to do**:
- Test in Incognito or with extensions disabled for your host.
- Confirm the backend route with `curl` before treating this as a server failure.

## Rate Limiting

### "Rate limit exceeded"

**Zoom Limits**:
- 10 requests/second per user
- 100 requests/second per app

**Solution**:
```javascript
// Implement exponential backoff
async function retryWithBackoff(fn, maxRetries = 3) {
  for (let i = 0; i < maxRetries; i++) {
    try {
      return await fn();
    } catch (error) {
      if (error.status === 429) {
        if (i === maxRetries - 1) break;  // No point waiting after the last attempt
        const delay = Math.pow(2, i) * 1000;
        await new Promise(resolve => setTimeout(resolve, delay));
      } else {
        throw error;
      }
    }
  }
  throw new Error('Max retries exceeded');
}
```
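
`retryWithBackoff` only retries when `fn` throws an error with a `status` property, but `fetch` resolves normally on a 429. A small wrapper bridges that gap. This is a sketch assuming Node.js 18+; `fetchOrThrow` and its `fetchImpl` parameter are hypothetical.

```javascript
// Hypothetical helper: turn non-2xx responses into errors that carry the status
async function fetchOrThrow(url, options = {}, fetchImpl = fetch) {
  const res = await fetchImpl(url, options);
  if (!res.ok) {
    const error = new Error(`Request failed (HTTP ${res.status})`);
    error.status = res.status;  // The field the retry loop checks for 429
    throw error;
  }
  return res;
}
```

Use it as `await retryWithBackoff(() => fetchOrThrow(url, options))`.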

## General App Issues

### "App not appearing in Team Chat"

**Cause**: Team Chat surface not enabled

**Solution**:
1. Go to Zoom Marketplace → Your App → Features → Surface
2. Check **Team Chat**
3. Configure Home URL and Domain Allow List
4. Save changes

### "Users can't install the app"

**Cause**: App not in Local Test or not published

**Solutions**:
1. **For testing**: Go to Local Test → Generate Authorization URL → Share with team
2. **For production**: Submit app for Zoom review and publish

## Debugging Tools

### Log All Webhooks

```javascript
// Requires a JSON body parser (e.g., express.json()) so req.body is populated
app.post('/webhook', (req, res) => {
  console.log('=== Webhook Received ===');
  console.log('Event:', req.body.event);
  console.log('Payload:', JSON.stringify(req.body.payload, null, 2));
  console.log('Headers:', req.headers);
  // ... handle webhook
});
```

### Test Token Generation

```javascript
// Test script: test-token.js
require('dotenv').config();
const { getChatbotToken } = require('./utils/auth');

(async () => {
  try {
    const token = await getChatbotToken();
    console.log('✅ Token generated successfully');
    console.log('Token:', token.substring(0, 20) + '...');
  } catch (error) {
    console.error('❌ Token error:', error.message);
  }
})();
```

### Verify Credentials

```javascript
// verify-setup.js
require('dotenv').config();

const required = [
  'ZOOM_CLIENT_ID',
  'ZOOM_CLIENT_SECRET',
  'ZOOM_BOT_JID',
  'ZOOM_VERIFICATION_TOKEN',
  'ZOOM_ACCOUNT_ID'
];

console.log('=== Credential Check ===');
required.forEach(key => {
  const value = process.env[key];
  if (!value) {
    console.error(`❌ Missing: ${key}`);
  } else {
    console.log(`✅ ${key}: ${value.substring(0, 10)}...`);
  }
});
```

## Getting Help

### Before Asking for Help

1. Check error messages in console/logs
2. Verify all credentials are correct
3. Test with curl or Postman
4. Review [official samples](https://github.com/zoom?q=chatbot)

### Where to Get Help

- [Zoom Developer Forum](https://devforum.zoom.us/)
- [GitHub Issues](https://github.com/zoom/chatbot-nodejs-quickstart/issues)
- [Developer Support](https://devsupport.zoom.us)

### Include in Support Requests

1. Zoom app type (General App OAuth)
2. Error message (full text)
3. Code snippet (sanitized - no credentials!)
4. Steps to reproduce
5. Expected vs actual behavior

## Next Steps

- [Webhook Architecture](../concepts/webhooks.md) - Deep dive into webhooks
- [Chatbot Setup](../examples/chatbot-setup.md) - Complete working example
- [API Reference](../references/api-reference.md) - Endpoint documentation
