# Deployment Issues

## Works Locally, Fails in Prod

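- DNS or HTTPS (TLS certificate) misconfiguration on the public hostname
- Outbound calls to Zoom (such as `zoom.us` and `api.zoom.us`) blocked by your environment's firewall or egress rules
- Missing environment variables or secrets
- Wrong env file loaded at runtime (common in split setups such as `team-chat-api/.env` and `chatbot-api/.env`)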
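
The last two causes are easier to spot if the service fails at startup instead of on the first request. This is a minimal sketch that resolves the env file from an explicit service directory and names the file it checked. The variable names `ZOOM_CLIENT_ID` and `ZOOM_CLIENT_SECRET`, the helper functions, and the simple `KEY=VALUE` parsing are assumptions; substitute whatever your app actually reads.

```python
import os
from pathlib import Path

# Hypothetical variable names: replace with the ones your service reads.
REQUIRED_VARS = ("ZOOM_CLIENT_ID", "ZOOM_CLIENT_SECRET")


def load_env_file(path):
    """Parse plain KEY=VALUE lines (no quoting or multi-line values)."""
    values = {}
    for raw_line in Path(path).read_text(encoding="utf-8").splitlines():
        line = raw_line.strip()
        if not line or line.startswith("#") or "=" not in line:
            continue  # Skip blanks, comments, and malformed lines.
        key, _, value = line.partition("=")
        values[key.strip()] = value.strip()
    return values


def load_config(service_dir, environ=None):
    """Merge the service's .env with the process environment, or fail fast."""
    env_path = Path(service_dir).resolve() / ".env"
    file_values = load_env_file(env_path) if env_path.is_file() else {}
    # Real environment variables override values from the file.
    config = {**file_values, **(os.environ if environ is None else environ)}
    missing = [name for name in REQUIRED_VARS if not config.get(name)]
    if missing:
        # Report variable names and the path only, never secret values.
        raise RuntimeError(f"Missing {', '.join(missing)} (env file checked: {env_path})")
    return config
```

Pass each service its own absolute directory (the one containing `team-chat-api/.env` or `chatbot-api/.env`) so the result does not depend on the working directory of the process manager.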

## Quick Prod Checklist

- Confirm the token endpoint is `https://zoom.us/oauth/token`
- Confirm the user OAuth authorize URL is `https://zoom.us/oauth/authorize`
- Confirm the current UI routes are `/team-chat/user-demo` and `/team-chat/bot-demo`
- Confirm the reverse proxy forwards `/team-chat/api/*` to the backend API
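
The checklist can be scripted as a post-deploy smoke test. This is one possible sketch: the OAuth URLs and UI routes come from the list above and `/team-chat/api/config` comes from the runbook's curl probes, while the config keys `token_url` and `authorize_url` and the function names are hypothetical.

```python
import urllib.error
import urllib.request

# The dict keys are hypothetical config names; the URLs are from the checklist.
EXPECTED_URLS = {
    "token_url": "https://zoom.us/oauth/token",
    "authorize_url": "https://zoom.us/oauth/authorize",
}

# "/team-chat/api/config" is one of the runbook's backend probe routes.
ROUTES = ("/team-chat/user-demo", "/team-chat/bot-demo", "/team-chat/api/config")


def check_oauth_urls(config):
    """Return one message per configured URL that differs from the expected value."""
    return [
        f"{key}: expected {expected}, got {config.get(key)}"
        for key, expected in EXPECTED_URLS.items()
        if config.get(key) != expected
    ]


def http_status(url):
    """Return the HTTP status code, including 4xx and 5xx responses."""
    try:
        with urllib.request.urlopen(url, timeout=5) as response:
            return response.status
    except urllib.error.HTTPError as err:
        return err.code


def check_routes(base_url, get_status=http_status):
    """Return one message per route that is unreachable or returns an error status."""
    problems = []
    for route in ROUTES:
        url = base_url.rstrip("/") + route
        try:
            status = get_status(url)
        except OSError as err:  # Covers DNS, TLS, connection, and timeout failures.
            problems.append(f"{url}: unreachable ({err})")
            continue
        if status >= 400:
            problems.append(f"{url}: HTTP {status}")
    return problems
```

Point `check_routes` at the public hostname so the request passes through the reverse proxy. A `200` on the API route is not proof of correct forwarding if the UI server answers unknown paths with its index page, so inspect the response body as well.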

## Webhooks Time Out

- Acknowledge the webhook request immediately and move long-running work (such as outbound API calls) to async jobs.
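
A minimal sketch of this acknowledge-then-process pattern, assuming a JSON payload and an in-process queue. The names `accept_webhook`, `process_event`, and `serve`, the `event` field, and port `8080` are illustrative, and request signature verification is left out for brevity but belongs before the enqueue step.

```python
import json
import queue
import threading
from http.server import BaseHTTPRequestHandler, ThreadingHTTPServer

jobs = queue.Queue()


def process_event(event):
    """Hypothetical placeholder for slow work such as outbound API calls."""
    print("processed", event.get("event"))  # "event" is an assumed field name.


def worker(handler):
    """Drain the queue forever; one failing job must not stop the thread."""
    while True:
        event = jobs.get()
        try:
            handler(event)
        except Exception as err:
            print("job failed:", err)
        finally:
            jobs.task_done()


def accept_webhook(body):
    """Parse and enqueue only, then return the HTTP status to send."""
    # Assumption: signature verification would run here, before enqueueing.
    try:
        event = json.loads(body)
    except ValueError:
        return 400
    if not isinstance(event, dict):
        return 400
    jobs.put(event)
    return 200


class WebhookHandler(BaseHTTPRequestHandler):
    def do_POST(self):
        length = int(self.headers.get("Content-Length", 0))
        self.send_response(accept_webhook(self.rfile.read(length)))
        self.send_header("Content-Length", "0")
        self.end_headers()


def serve(port=8080):  # Port is an arbitrary example value.
    threading.Thread(target=worker, args=(process_event,), daemon=True).start()
    ThreadingHTTPServer(("", port), WebhookHandler).serve_forever()
```

Calling `serve()` starts the worker thread and the HTTP listener. An in-memory queue loses pending jobs when the process restarts, so a production deployment would likely use a durable queue instead.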
