# Message Issues

## Messages Not Sending

- Confirm you're calling the correct API with the credentials it expects:
  - The Team Chat API uses a user OAuth token.
  - The Chatbot API uses a bot token plus the bot's `robot_jid`.
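
One way to avoid mixing up the two APIs is to give each its own request builder. This is a minimal sketch that builds requests without sending them. The base URL, endpoint paths, and every payload field other than `robot_jid` are assumptions to verify against the current Zoom API reference, and the helper names are hypothetical.

```python
import json
import urllib.request

# Assumption: base URL; verify against the Zoom API reference.
BASE_URL = "https://api.zoom.us/v2"


def _post(path: str, token: str, payload: dict) -> urllib.request.Request:
    """Build (but do not send) a JSON POST with a bearer token."""
    return urllib.request.Request(
        BASE_URL + path,
        data=json.dumps(payload).encode("utf-8"),
        headers={
            "Authorization": f"Bearer {token}",
            "Content-Type": "application/json",
        },
        method="POST",
    )


def team_chat_request(user_token: str, channel_id: str, text: str):
    """Hypothetical helper: Team Chat API call using a user OAuth token."""
    # Assumption: path and the "message"/"to_channel" field names.
    payload = {"message": text, "to_channel": channel_id}
    return _post("/chat/users/me/messages", user_token, payload)


def chatbot_request(bot_token: str, robot_jid: str, to_jid: str,
                    account_id: str, content: dict):
    """Hypothetical helper: Chatbot API call using a bot token."""
    # Fail early rather than sending a request without the bot's identity.
    if not robot_jid:
        raise ValueError("Chatbot API requests need a robot_jid")
    # Assumption: path and all field names except "robot_jid".
    payload = {
        "robot_jid": robot_jid,
        "to_jid": to_jid,
        "account_id": account_id,
        "content": content,
    }
    return _post("/im/chat/messages", bot_token, payload)
```

Pass either result to `urllib.request.urlopen` to send it. Naming the token parameter after its type makes a swapped credential easier to spot at the call site.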

## Card Not Rendering

- Validate the card JSON payload against known-good examples.
- Reduce the payload to a minimal card, then add components back one at a time until rendering breaks, which isolates the failing component.
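
The incremental approach can be sketched as a loop that starts from a minimal card and grows it one component at a time. The `head`/`body` layout and the `message` component shape are assumptions to check against a known-good payload. The function names are hypothetical, and `renders` stands in for however you confirm rendering (for example, sending the card to a test channel and inspecting it).

```python
from typing import Callable, Optional


def first_failing_component(
    components: list,
    renders: Callable[[dict], bool],
) -> Optional[int]:
    """Hypothetical helper: index of the first component that breaks the card."""
    # Assumption: a header plus one text block is a valid minimal card.
    body = [{"type": "message", "text": "baseline"}]
    head = {"text": "Render test"}

    # If the baseline fails, the added components are not the cause.
    if not renders({"head": head, "body": body}):
        raise RuntimeError("minimal card does not render")

    for index, component in enumerate(components):
        body = body + [component]  # add one component per attempt
        if not renders({"head": head, "body": body}):
            return index
    return None  # every component rendered


def stub_renders(card: dict) -> bool:
    """Hypothetical stand-in: treats any component without text as broken."""
    return all("text" in item for item in card["body"])


parts = [{"type": "message", "text": "Build passed"}, {"type": "message"}]
print(first_failing_component(parts, stub_renders))  # prints 1
```

The returned index marks where rendering first breaks. The cause may be that component alone or its combination with earlier ones, so retest it by itself on the minimal card.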

