# OAuth Issues (Team Chat API)

## "Invalid redirect" / redirect mismatch

- The redirect URL sent in the token exchange must exactly match the one configured for your app in Marketplace (scheme, host, port, path, and trailing slash).
- Use the correct endpoint for each step:
  - authorize: `https://zoom.us/oauth/authorize`
  - token exchange: `https://zoom.us/oauth/token`
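
One way to avoid a mismatch is to define the redirect URL once and reuse it in both steps. The sketch below assumes the standard OAuth 2.0 authorization code parameters (RFC 6749) with HTTP Basic client authentication; the redirect URL and helper names are hypothetical.

```python
import base64
from urllib.parse import urlencode
from urllib.request import Request

AUTHORIZE_URL = "https://zoom.us/oauth/authorize"
TOKEN_URL = "https://zoom.us/oauth/token"
# Hypothetical value: replace with the exact URL configured in Marketplace.
REDIRECT_URI = "https://example.com/oauth/callback"


def build_authorize_url(client_id: str, state: str) -> str:
    """Hypothetical helper: URL the user's browser is sent to."""
    query = urlencode({
        "response_type": "code",
        "client_id": client_id,
        "redirect_uri": REDIRECT_URI,
        "state": state,
    })
    return f"{AUTHORIZE_URL}?{query}"


def build_token_request(client_id: str, client_secret: str, code: str) -> Request:
    """Hypothetical helper: builds (but does not send) the server-side exchange."""
    # Assumption: client credentials go in an HTTP Basic header.
    creds = base64.b64encode(f"{client_id}:{client_secret}".encode()).decode()
    body = urlencode({
        "grant_type": "authorization_code",
        "code": code,
        "redirect_uri": REDIRECT_URI,  # same constant as the authorize step
    }).encode()
    headers = {
        "Authorization": f"Basic {creds}",
        "Content-Type": "application/x-www-form-urlencoded",
    }
    return Request(TOKEN_URL, data=body, headers=headers, method="POST")
```

Because both requests read the same constant, only that one value needs to be compared against Marketplace.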

## "Invalid access token, does not contain scopes"

- Add the missing scope to your app in Marketplace.
- Have the user reauthorize after any scope change; tokens issued earlier keep their original scopes.
- Confirm you're using the user's access token for Team Chat API calls.
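
To tell whether a stored token predates a scope change, you can compare the scopes it was granted with the ones your calls need. This is a minimal sketch, assuming the token response carries a space-separated `scope` field as in RFC 6749; the helper and the scope names are hypothetical placeholders, not real Zoom scopes.

```python
def missing_scopes(token_response: dict, required: set) -> set:
    """Hypothetical helper: return required scopes the token was not granted."""
    # Assumption: `scope` is a space-separated string in the token response.
    granted = set(token_response.get("scope", "").split())
    return required - granted


# Placeholder scope names: substitute the ones configured in Marketplace.
REQUIRED_SCOPES = {"example:read", "example:write"}

missing = missing_scopes({"scope": "example:read"}, REQUIRED_SCOPES)
if missing:
    print("Reauthorization needed for:", ", ".join(sorted(missing)))
```

Running this check right after the token exchange surfaces the problem before the first API call fails.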

## Token expired

- Exchange the refresh token at the token endpoint for a new access token.
- If the refresh fails, the user likely needs to reauthorize.
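
The refresh-or-reauthorize decision can be sketched as follows. It assumes standard OAuth 2.0 field names (`access_token`, `refresh_token`, `expires_in`) and that a rejected refresh token is reported as `invalid_grant`; check the actual error body you receive. `post_token` is a hypothetical callable that POSTs a form to the token endpoint with your client credentials and returns `(status, json_body)`.

```python
import time
from typing import Callable, Tuple


class ReauthorizationRequired(Exception):
    """Hypothetical error: send the user through the authorize step again."""


def refresh_tokens(tokens: dict, post_token: Callable[[dict], Tuple[int, dict]]) -> dict:
    """Hypothetical helper: return a new token record to persist."""
    status, body = post_token({
        "grant_type": "refresh_token",
        "refresh_token": tokens["refresh_token"],
    })
    if status == 200:
        return {
            "access_token": body["access_token"],
            # Keep the new refresh token if one is issued, else reuse the old one.
            "refresh_token": body.get("refresh_token", tokens["refresh_token"]),
            "expires_at": time.time() + body["expires_in"],
        }
    # Assumption: an expired or revoked refresh token yields `invalid_grant`.
    if body.get("error") == "invalid_grant":
        raise ReauthorizationRequired()
    # Other failures (bad client credentials, outages) are not fixed by reauthorizing.
    raise RuntimeError(f"token refresh failed with HTTP {status}")
```

Persist the whole returned record: if the server issues a new refresh token and you keep using the old one, later refreshes may fail.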

## Callback succeeds but app still has no token

- Verify that the callback route actually exchanges `code` for a token server-side.
- Verify that `state` is validated and has not expired.
- Verify that the token is persisted where your UI reads it from (session, database, or local storage for demos only).
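
These three checks can be combined in one framework-agnostic callback handler. This is a minimal sketch: the in-memory stores, the 10-minute `state` lifetime, and all function names are assumptions, and `exchange_code` is a hypothetical callable that performs the server-side token exchange.

```python
import secrets
import time
from typing import Callable

STATE_TTL_SECONDS = 600  # assumption: choose a lifetime that suits your app

# Hypothetical in-memory stores; use a session or database in production.
pending_states = {}  # session_id -> (state, issued_at)
token_store = {}     # session_id -> token response


def issue_state(session_id: str) -> str:
    """Create the `state` value to include in the authorize URL."""
    state = secrets.token_urlsafe(32)
    pending_states[session_id] = (state, time.time())
    return state


def handle_callback(session_id: str, params: dict,
                    exchange_code: Callable[[str], dict]) -> None:
    # 1. Validate `state`; pop() makes it single-use.
    entry = pending_states.pop(session_id, None)
    if entry is None:
        raise ValueError("no pending state for this session")
    expected, issued_at = entry
    received = params.get("state", "")
    if not secrets.compare_digest(expected.encode(), received.encode()):
        raise ValueError("state mismatch")
    if time.time() - issued_at > STATE_TTL_SECONDS:
        raise ValueError("state expired")

    # 2. Exchange `code` server-side.
    code = params.get("code")
    if not code:
        raise ValueError("callback has no code")
    tokens = exchange_code(code)

    # 3. Persist the token under the key the UI looks up.
    token_store[session_id] = tokens
```

A distinct error for each check shows which step the callback stopped at.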
