# Webhook Issues (Chatbot API)

## No Events Arriving

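- Ensure your endpoint is publicly reachable over HTTPS (a `localhost` or private-network URL cannot receive webhooks directly).
- Confirm the app is installed on the correct account and subscribed to the events you expect.
- Check verification settings: the secret token your endpoint uses must match the one configured for the app, and the endpoint must complete the validation flow.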
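
A minimal sketch of the verification check, covering the validation reply and per-request signature checking with HMAC-SHA256. The event name `endpoint.url_validation`, the `plainToken`/`encryptedToken` fields, the `x-zm-request-timestamp`/`x-zm-signature` headers, and the `v0:{timestamp}:{body}` message format are assumptions to confirm against the current Zoom webhook docs. The function names are hypothetical.

```python
import hashlib
import hmac
from typing import Optional


def _hmac_hex(secret_token: str, message: bytes) -> str:
    """Return the hex HMAC-SHA256 of message, keyed by the secret token."""
    return hmac.new(secret_token.encode("utf-8"), message, hashlib.sha256).hexdigest()


def build_validation_response(secret_token: str, event: dict) -> Optional[dict]:
    """Hypothetical helper: return the JSON reply for a validation request, else None."""
    # Assumption: event name and field names match Zoom's validation flow.
    if event.get("event") != "endpoint.url_validation":
        return None
    plain_token = event["payload"]["plainToken"]
    return {
        "plainToken": plain_token,
        "encryptedToken": _hmac_hex(secret_token, plain_token.encode("utf-8")),
    }


def is_valid_signature(
    secret_token: str, timestamp: str, raw_body: bytes, signature: str
) -> bool:
    """Hypothetical helper: check a request signature against the raw body."""
    # Assumption: timestamp comes from x-zm-request-timestamp, signature from
    # x-zm-signature, and the signed message is "v0:{timestamp}:{body}".
    message = b"v0:" + timestamp.encode("utf-8") + b":" + raw_body
    expected = "v0=" + _hmac_hex(secret_token, message)
    # Constant-time comparison avoids leaking matching prefixes through timing.
    return hmac.compare_digest(expected.encode("utf-8"), signature.encode("utf-8"))
```

The sketch hashes the raw request bytes because parsing and re-serializing the JSON can change whitespace or key order. That breaks the signature match, and your endpoint then rejects valid events.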

## Duplicate Events

- The same webhook event can be delivered more than once.
- Make your handler idempotent: store the IDs of processed events (if the payload provides them) and skip any ID you have already seen.
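
A minimal deduplication sketch, assuming SQLite as the store, for when an event ID is available. The `ProcessedEvents` class, its table, and the `event_id` parameter are hypothetical.

```python
import sqlite3
from typing import Callable


class ProcessedEvents:
    """Hypothetical store that runs a handler once per event key."""

    def __init__(self, path: str = ":memory:") -> None:
        # Use a file path in practice so keys survive restarts.
        self._db = sqlite3.connect(path)
        with self._db:
            self._db.execute(
                "CREATE TABLE IF NOT EXISTS processed (event_key TEXT PRIMARY KEY)"
            )

    def handle_once(
        self,
        raw_body: bytes,
        handler: Callable[[bytes], None],
        event_id: str,
    ) -> bool:
        """Return True if the handler ran, False if the event was a duplicate."""
        event_key = event_id
        # Claim the key first; the primary key makes a repeat insert a no-op.
        with self._db:
            cursor = self._db.execute(
                "INSERT OR IGNORE INTO processed (event_key) VALUES (?)", (event_key,)
            )
        if cursor.rowcount == 0:
            return False
        try:
            handler(raw_body)
        except Exception:
            # Release the claim so a later redelivery can be processed.
            with self._db:
                self._db.execute(
                    "DELETE FROM processed WHERE event_key = ?", (event_key,)
                )
            raise
        return True
```

Claiming the key in a single insert avoids the race in a separate check-then-write. The trade-off is that a process crash mid-handler leaves the key claimed, so that event is skipped on redelivery. When `handle_once` returns `False`, still respond with a success status so the duplicate is acknowledged.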

