# UI Toolkit 5-Minute Preflight Runbook

Use this before deep debugging. It catches the most common UI Toolkit failures quickly.

## Skill Doc Standard Note

- The standard agent-skill entrypoint is `SKILL.md`.
- This runbook is a recommended operational convention, not a required skill file.
- `SKILL.md` also serves as the navigation hub for larger skill docs.

## 1) Confirm Token Source

- UI Toolkit still requires a Video SDK JWT to join a session.
- Generate the JWT server-side only; never expose the SDK secret to the client.
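One quick way to confirm the secret stays server-side is to search the client build output for it. This is a minimal sketch: `check_secret_not_bundled` is a hypothetical helper, and it only catches the secret as a verbatim string, not encoded or split copies.

```bash
# Hypothetical helper: fail if the SDK secret appears verbatim in client build output.
# Returns 0 if clean, 1 if the secret is found, 2 on bad arguments.
check_secret_not_bundled() {
  local build_dir="${1:-}" secret="${2:-}"
  if [ -z "$secret" ] || [ ! -d "$build_dir" ]; then
    echo "usage: check_secret_not_bundled <build_dir> <secret>" >&2
    return 2
  fi
  # -r: recurse, -F: literal match, -l: print file names only (not the secret)
  if grep -rlF -e "$secret" "$build_dir"; then
    echo "FAIL: SDK secret found in the files listed above" >&2
    return 1
  fi
  echo "OK: SDK secret not found in $build_dir"
}
```

For example, `check_secret_not_bundled ./dist "$SDK_SECRET"`, where `./dist` and `SDK_SECRET` are placeholders for your own client output directory and secret variable.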

## 2) Confirm Basic Config

- `videoSDKJWT`, `sessionName`, and `userName` must all be present in the session config.
- Verify that the features enabled in the config match the UI behavior you expect.
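The required-field check can be scripted against a JSON dump of the config your app passes in. This is a rough sketch: `check_session_config` is a hypothetical helper, and it assumes each key and its string value sit on the same line, since it pattern-matches rather than parses JSON.

```bash
# Hypothetical helper: report required config keys that are missing or empty.
# Assumption: the file is a JSON dump with each key and string value on one line.
check_session_config() {
  local file="$1" key missing=0
  for key in videoSDKJWT sessionName userName; do
    # Match "key": "<at least one character>"
    if ! grep -Eq "\"$key\"[[:space:]]*:[[:space:]]*\"[^\"]+\"" "$file"; then
      echo "missing or empty: $key"
      missing=1
    fi
  done
  return "$missing"
}
```

The dump contains a live JWT, so delete the file after running the check.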

## 3) Confirm Framework Constraints

- Check the installed package's peer dependencies; a React version mismatch is common.
- In SSR frameworks, load the toolkit client-side only and clean it up on unmount.
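For the peer dependency check, it helps to see the installed React version next to the ranges the toolkit declares. This is a minimal sketch: `show_peer_deps` is a hypothetical helper, and it assumes a `node_modules` layout with pretty-printed `package.json` files. Pass the package name listed in your own dependencies.

```bash
# Hypothetical helper: print the installed React version and a package's peer ranges.
# Assumption: node_modules layout with pretty-printed (multi-line) package.json files.
show_peer_deps() {
  local pkg="$1" root="${2:-.}" react_version
  # Take the first "version" field in React's package.json
  react_version=$(sed -n 's/^[[:space:]]*"version":[[:space:]]*"\([^"]*\)".*/\1/p' \
    "$root/node_modules/react/package.json" | head -n 1)
  echo "installed react: ${react_version:-not found}"
  # Print from the peerDependencies key through the next closing brace
  sed -n '/"peerDependencies"[[:space:]]*:/,/}/p' "$root/node_modules/$pkg/package.json"
}
```

Compare the two by eye; `npm ls react` is another option, as it marks unsatisfied ranges as invalid.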

## 4) Confirm CSS and Lifecycle

- Ensure the toolkit CSS is loaded on the page that renders the session.
- Call `closeSession`/`destroy` on teardown to avoid stale UI state.
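A static search of your source can flag when either step is absent entirely. This is a coarse sketch: `check_css_and_teardown` is a hypothetical helper, and the stylesheet name is an argument because it depends on your installed package.

```bash
# Hypothetical helper: check that source references the toolkit CSS and a teardown call.
# Assumption: css_name is the stylesheet file name shipped with your installed package.
check_css_and_teardown() {
  local src_dir="$1" css_name="$2" status=0
  if ! grep -rqF -e "$css_name" "$src_dir"; then
    echo "no reference to $css_name"
    status=1
  fi
  # Any closeSession( or destroy( call counts as a match
  if ! grep -rqE -e '(closeSession|destroy)\(' "$src_dir"; then
    echo "no closeSession/destroy call found"
    status=1
  fi
  return "$status"
}
```

A pass only means the strings exist somewhere; an unrelated `destroy(` call also matches, so still confirm the call runs on teardown.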

## 5) Confirm Deployment Paths

- In basePath/subpath deployments, verify that API route URLs and asset paths include the prefix.
- If the API returns HTML instead of JSON, re-check the route mapping and proxy rules.
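The HTML-instead-of-JSON symptom can be detected from the response `Content-Type`. This is a minimal sketch: `probe_json_route` is a hypothetical helper, and it assumes the route answers a plain GET without authentication.

```bash
# Hypothetical helper: classify an API route by its response Content-Type.
# Assumption: the route answers an unauthenticated GET request.
probe_json_route() {
  # Join base URL (including any basePath) and route with a single slash
  local url="${1%/}/${2#/}" ctype
  ctype=$(curl -sS -o /dev/null -w '%{content_type}' "$url") || return 2
  case "$ctype" in
    application/json*) echo "OK: $url returned JSON" ;;
    text/html*) echo "FAIL: $url returned HTML (check route mapping/proxy)"; return 1 ;;
    *) echo "FAIL: $url returned '${ctype:-no content type}'"; return 1 ;;
  esac
}
```

Run it once with the basePath and once without (for example, the placeholder bases `https://example.com/app` and `https://example.com` with route `/api/token`) to see which URL actually reaches the API.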

## 6) Quick Probes

- The token endpoint returns the token in a JSON response.
- `joinSession` succeeds and session events fire.
- Closing the session cleans up the container without errors.

### Copy/Paste Validation Commands

```bash
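# Report an error if the base URL (including any basePath) is unset or empty
: "${UI_TOOLKIT_BASE_URL:?set UI_TOOLKIT_BASE_URL first}"

# 1) Verify token endpoint responds with JSON
curl -sS -i "$UI_TOOLKIT_BASE_URL/api/token"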

# 2) Verify app route is reachable
curl -sS -i "$UI_TOOLKIT_BASE_URL"
```

Expected: valid JSON from the token endpoint and valid HTML from the app route.

## 7) Fast Decision Tree

- **Session won't join** -> invalid/missing JWT or bad session config.
- **UI partially broken** -> missing CSS or unsupported feature config.
- **Works locally, fails in production** -> basePath/proxy mismatch.
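For the "session won't join" branch, decoding the token can rule out a malformed or expired JWT. This is a minimal sketch: `check_jwt_exp` is a hypothetical helper, it assumes the token carries the standard numeric `exp` claim and that `base64 -d` is available, and it does not verify the signature.

```bash
# Hypothetical helper: check JWT shape and expiry. Does NOT verify the signature.
# Assumption: the payload has a numeric "exp" claim (seconds since the Unix epoch).
check_jwt_exp() {
  local token="${1:-}" payload exp
  case "$token" in
    *.*.*) ;;
    *) echo "FAIL: expected header.payload.signature"; return 1 ;;
  esac
  # Convert the base64url payload to standard base64 and restore padding
  payload=$(printf '%s' "$token" | cut -d. -f2 | tr '_-' '/+')
  while [ $(( ${#payload} % 4 )) -ne 0 ]; do payload="${payload}="; done
  payload=$(printf '%s' "$payload" | base64 -d) || { echo "FAIL: bad payload"; return 1; }
  exp=$(printf '%s\n' "$payload" | sed -n 's/.*"exp"[[:space:]]*:[[:space:]]*\([0-9][0-9]*\).*/\1/p')
  if [ -z "$exp" ]; then
    echo "FAIL: no exp claim"
    return 1
  fi
  if [ "$exp" -le "$(date +%s)" ]; then
    echo "FAIL: token expired"
    return 1
  fi
  echo "OK: token not expired"
}
```

If the token passes and the join still fails, move on to the signing secret and the session config.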

## 8) SDK Selection Guardrail

- Use UI Toolkit when you want a low-code, prebuilt Video SDK UI.
- Use the raw Video SDK when you need fully custom rendering and control.
