---
name: ui-toolkit/web
description: "Reference skill for Zoom Video SDK UI Toolkit. Use after routing to a web video workflow when you want prebuilt React UI instead of building a fully custom Video SDK interface."
user-invocable: false
triggers:
  - "ui toolkit"
  - "zoom ui"
  - "prebuilt video ui"
  - "video conferencing ui"
  - "zoom video ui toolkit"
  - "uitoolkit"
  - "ready-made zoom ui"
---

# Zoom Video SDK UI Toolkit

Background reference for the prebuilt Zoom Video SDK UI Toolkit on web. Prefer `choose-zoom-approach` first when the user might still need Meeting SDK instead.

- **Official Documentation**: https://developers.zoom.us/docs/video-sdk/web/ui-toolkit/
- **API Reference**: https://marketplacefront.zoom.us/sdk/uitoolkit/web/
- **NPM Package**: https://www.npmjs.com/package/@zoom/videosdk-zoom-ui-toolkit
- **Live Demo**: https://sdk.zoom.com/videosdk-uitoolkit

## Quick Links

**New to UI Toolkit? Follow this path:**

1. **Quick Start** - Get running in 5 minutes (see below)
2. **JWT Authentication** - Server-side token generation (required)
3. **Composite vs Components** - Choose between the full UI in one container and individual UI pieces
4. **Framework Integration** - React and Next.js patterns below; Vue and Angular samples under Sample Applications
5. **Integrated Index** - Full navigation, later in this file

**Having issues?**
- Session not joining → Check JWT Authentication (most common issue)
- React 18 peer dependency error → See Installation section
- CSS not loading → See [Troubleshooting](troubleshooting/common-issues.md)
- Components not showing → Check Component Lifecycle
- Start with preflight checks → [5-Minute Runbook](RUNBOOK.md)

## Overview

The Zoom Video SDK UI Toolkit is a **pre-built video UI library** that renders complete video conferencing experiences with minimal code. Unlike the raw Video SDK, the UI Toolkit provides:

- ✅ **Ready-to-use UI** - Professional video interface out of the box
- ✅ **Zero UI code** - No need to build video layouts, controls, or participant management
- ✅ **Framework agnostic** - Works with React, Vue, Angular, Next.js, vanilla JS
- ✅ **Highly customizable** - Choose which features to enable, customize themes
- ✅ **Built-in features** - Chat, screen share, settings, virtual backgrounds included

**When to use UI Toolkit:**
- You want a complete video solution quickly
- You need Zoom-like UI consistency
- You don't want to build custom video UI
- You need standard features (chat, share, participants)

**When to use raw Video SDK instead:**
- You need complete control over a custom UI
- You're building a non-standard video experience
- You need access to raw video/audio data
- You want to build your own rendering pipeline

## Installation

```bash
npm install @zoom/videosdk-zoom-ui-toolkit jsrsasign
npm install -D @types/jsrsasign
```

**Note**: React support depends on the UI Toolkit version. Check the package peer dependencies for your installed version (React 18 is commonly required).
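
One way to run that check is to read the installed package's manifest. This is a minimal Node.js sketch: `readReactPeerRange` is a hypothetical helper, and it assumes a standard npm layout with the package under `node_modules/` in the project root.

```javascript
const fs = require("node:fs");
const path = require("node:path");

// Hypothetical helper: returns the React range the installed toolkit declares, or null.
function readReactPeerRange(projectRoot) {
  // Assumption: standard npm layout under <projectRoot>/node_modules.
  const manifestPath = path.join(
    projectRoot,
    "node_modules",
    "@zoom",
    "videosdk-zoom-ui-toolkit",
    "package.json"
  );
  if (!fs.existsSync(manifestPath)) return null; // Package is not installed.

  const manifest = JSON.parse(fs.readFileSync(manifestPath, "utf8"));
  return manifest.peerDependencies?.react ?? null;
}

console.log(readReactPeerRange(process.cwd()) ?? "No React peer range found");
```

Compare the printed range with the `react` version in your own `package.json`.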

## Quick Start

### Basic Usage (Vanilla JS)

```javascript
import uitoolkit from "@zoom/videosdk-zoom-ui-toolkit";
import "@zoom/videosdk-ui-toolkit/dist/videosdk-zoom-ui-toolkit.css";

const container = document.getElementById("sessionContainer");

const config = {
  videoSDKJWT: "your_jwt_token",
  sessionName: "my-session",
  userName: "John Doe",
  sessionPasscode: "",
  features: ["video", "audio", "share", "chat", "users", "settings"],
};

uitoolkit.joinSession(container, config);

uitoolkit.onSessionJoined(() => {
  console.log("Session joined");
});

uitoolkit.onSessionClosed(() => {
  console.log("Session closed");
  uitoolkit.destroy(); // Clean up the UI Toolkit instance
});
```

### Next.js / React Integration

```typescript
'use client';

import { useEffect, useRef } from 'react';

export default function VideoSession({ jwt, sessionName, userName }) {
  const containerRef = useRef<HTMLDivElement>(null);
  const uitoolkitRef = useRef<any>(null);

  useEffect(() => {
    let isMounted = true;

    const init = async () => {
      const uitoolkitModule = await import('@zoom/videosdk-zoom-ui-toolkit');
      const uitoolkit = uitoolkitModule.default;
      uitoolkitRef.current = uitoolkit;
      
      // If TypeScript complains about CSS imports, configure your app to allow them
      // (for example via a global `declare module \"*.css\";`), or import the CSS from
      // a global entrypoint (Next.js layout/_app) instead of inlining here.
      await import('@zoom/videosdk-ui-toolkit/dist/videosdk-zoom-ui-toolkit.css');

      if (!isMounted || !containerRef.current) return;

      const config: any = {
        videoSDKJWT: jwt,
        sessionName: sessionName,
        userName: userName,
        sessionPasscode: '',
        features: ['video', 'audio', 'share', 'chat', 'users', 'settings'],
      };

      uitoolkit.joinSession(containerRef.current, config);
      uitoolkit.onSessionJoined(() => console.log('Joined'));
      uitoolkit.onSessionClosed(() => console.log('Closed'));
    };

    init();

    return () => {
      isMounted = false;
      if (uitoolkitRef.current && containerRef.current) {
        try {
          uitoolkitRef.current.closeSession(containerRef.current);
        } catch (e) {}
      }
    };
  }, [jwt, sessionName, userName]);

  return <div ref={containerRef} style={{ width: '100%', height: '100vh' }} />;
}
```

## Available Features

| Feature | Description |
|---------|-------------|
| `video` | Enable video layout and send/receive video |
| `audio` | Show audio button, send/receive audio |
| `share` | Screen sharing |
| `chat` | In-session messaging |
| `users` | Participant list |
| `settings` | Device selection, virtual background |
| `preview` | Pre-join camera/mic preview |
| `recording` | Cloud recording (paid plan) |
| `leave` | Leave/end session button |
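
This file uses two config shapes: a `features` array (Quick Start) and a `featuresOptions` object (Minimal Working Example). The sketch below converts the first into the second. `toFeaturesOptions` is a hypothetical helper, and it assumes the `featuresOptions` keys match the names in the table above; confirm the accepted shape and keys in the API Reference for your installed version.

```javascript
// Assumption: featuresOptions uses the same keys as the feature table.
const ALL_FEATURES = [
  "video", "audio", "share", "chat", "users",
  "settings", "preview", "recording", "leave",
];

// Hypothetical helper: sets an explicit enable flag for every listed feature.
function toFeaturesOptions(enabledFeatures) {
  return Object.fromEntries(
    ALL_FEATURES.map((name) => [name, { enable: enabledFeatures.includes(name) }])
  );
}

const featuresOptions = toFeaturesOptions(["video", "audio", "chat"]);
console.log(featuresOptions.chat.enable); // true
console.log(featuresOptions.recording.enable); // false
```

Setting every flag explicitly avoids depending on whatever default the toolkit applies to an omitted feature.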

## Troubleshooting

- **[troubleshooting/common-issues.md](troubleshooting/common-issues.md)** - CSS, SSR, JWT/session join, customization limits

## JWT Token Generation (Server-Side)

**Required**: Generate JWTs on your server. Never expose the SDK secret client-side.

### Node.js / Next.js API Route

```typescript
import { NextRequest, NextResponse } from 'next/server';
import { KJUR } from 'jsrsasign';

const ZOOM_VIDEO_SDK_KEY = process.env.ZOOM_VIDEO_SDK_KEY;
const ZOOM_VIDEO_SDK_SECRET = process.env.ZOOM_VIDEO_SDK_SECRET;

export async function POST(request: NextRequest) {
  const { sessionName, role, userName } = await request.json();

  if (!sessionName || role === undefined) {
    return NextResponse.json({ error: 'Missing params' }, { status: 400 });
  }

  const iat = Math.floor(Date.now() / 1000);
  const exp = iat + 60 * 60 * 2; // 2 hours

  const oHeader = { alg: 'HS256', typ: 'JWT' };
  const oPayload = {
    app_key: ZOOM_VIDEO_SDK_KEY,
    role_type: role, // 0 = participant, 1 = host
    tpc: sessionName,
    version: 1,
    iat,
    exp,
    user_identity: userName || 'User',
  };

  const signature = KJUR.jws.JWS.sign(
    'HS256',
    JSON.stringify(oHeader),
    JSON.stringify(oPayload),
    ZOOM_VIDEO_SDK_SECRET
  );

  return NextResponse.json({ signature });
}
```
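
To show what the signing call produces, here is a minimal sketch that swaps `jsrsasign` for Node's built-in `crypto` module: base64url-encode the header and payload, then append their HMAC-SHA256 signature. `signHs256` is a hypothetical helper, and the key, secret, and session name are placeholders.

```javascript
const { createHmac } = require("node:crypto");

// Hypothetical helper: builds a header.payload.signature token signed with HS256.
function signHs256(payload, secret) {
  const encode = (value) => Buffer.from(JSON.stringify(value)).toString("base64url");
  const signingInput = `${encode({ alg: "HS256", typ: "JWT" })}.${encode(payload)}`;
  const signature = createHmac("sha256", secret).update(signingInput).digest("base64url");
  return `${signingInput}.${signature}`;
}

const iat = Math.floor(Date.now() / 1000);
const token = signHs256(
  {
    app_key: "placeholder-key", // Placeholder: read from an environment variable.
    role_type: 0,
    tpc: "my-session",
    version: 1,
    iat,
    exp: iat + 60 * 60 * 2, // 2 hours
  },
  "placeholder-secret" // Placeholder: keep the real secret on the server.
);
console.log(token.split(".").length); // 3
```

The payload is encoded, not encrypted, so anyone holding the token can read its fields.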

### JWT Payload Fields

| Field | Required | Description |
|-------|----------|-------------|
| `app_key` | Yes | Your Video SDK Key |
| `role_type` | Yes | 0 = participant, 1 = host |
| `tpc` | Yes | Session/topic name |
| `version` | Yes | Always 1 |
| `iat` | Yes | Issued at (Unix timestamp) |
| `exp` | Yes | Expiration (Unix timestamp) |
| `user_identity` | No | User identifier |
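
When a session will not join, it can help to compare the token against this table. The sketch below is a debugging aid for Node.js: `checkVideoSdkJwt` is a hypothetical helper that decodes the payload without verifying the signature, and it assumes `tpc` should equal the `sessionName` passed to `joinSession`, as in the API route above.

```javascript
const REQUIRED_FIELDS = ["app_key", "role_type", "tpc", "version", "iat", "exp"];

// Hypothetical helper: lists payload problems. It does NOT verify the signature.
function checkVideoSdkJwt(token, sessionName, nowSeconds = Math.floor(Date.now() / 1000)) {
  const parts = token.split(".");
  if (parts.length !== 3) return ["not in header.payload.signature form"];

  const payload = JSON.parse(Buffer.from(parts[1], "base64url").toString("utf8"));
  const problems = REQUIRED_FIELDS
    .filter((field) => payload[field] === undefined)
    .map((field) => `missing ${field}`);

  if (payload.role_type !== undefined && ![0, 1].includes(payload.role_type)) {
    problems.push("role_type must be 0 or 1");
  }
  // Assumption: tpc must match the session name used when joining.
  if (payload.tpc !== undefined && payload.tpc !== sessionName) {
    problems.push("tpc does not match sessionName");
  }
  if (payload.exp !== undefined && payload.exp <= nowSeconds) {
    problems.push("token has expired");
  }
  return problems;
}
```

An empty result only means the payload looks well-formed; a wrong SDK secret still produces a token that fails to join.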

## API Reference

### Core Methods

```javascript
uitoolkit.joinSession(container, config);
uitoolkit.closeSession(container);
```

### Event Listeners

```javascript
uitoolkit.onSessionJoined(callback);
uitoolkit.onSessionClosed(callback);
uitoolkit.offSessionJoined(callback);
uitoolkit.offSessionClosed(callback);
```
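
A minimal sketch of pairing each `on*` call with its `off*` counterpart. `subscribeToSession` is a hypothetical helper, and it assumes the `off*` methods expect the same function reference that was passed to `on*`.

```javascript
// Hypothetical helper: registers both listeners and returns a function that removes them.
function subscribeToSession(uitoolkit, { onJoined, onClosed }) {
  uitoolkit.onSessionJoined(onJoined);
  uitoolkit.onSessionClosed(onClosed);

  return function unsubscribe() {
    // Assumption: listeners are removed by reference, so reuse the same functions.
    uitoolkit.offSessionJoined(onJoined);
    uitoolkit.offSessionClosed(onClosed);
  };
}
```

Keeping the returned `unsubscribe` function next to the subscription makes it easy to call from a framework cleanup hook.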

### Component Methods

```javascript
uitoolkit.showChatComponent(container);
uitoolkit.hideChatComponent(container);
uitoolkit.showUsersComponent(container);
uitoolkit.hideUsersComponent(container);
uitoolkit.showControlsComponent(container);
uitoolkit.hideControlsComponent(container);
uitoolkit.showSettingsComponent(container);
uitoolkit.hideSettingsComponent(container);
uitoolkit.hideAllComponents();
```
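
Component methods must not run before `joinSession`. One way to respect that ordering is sketched below: `joinWithComponents` and its container arguments are hypothetical. Check the API Reference for any config that component mode needs in your version.

```javascript
// Hypothetical helper: joins, then mounts individual components into their own containers.
function joinWithComponents(uitoolkit, sessionEl, config, { controlsEl, chatEl }) {
  uitoolkit.joinSession(sessionEl, config);

  // Show components after joinSession, never before.
  uitoolkit.showControlsComponent(controlsEl);
  uitoolkit.showChatComponent(chatEl);
  uitoolkit.onSessionClosed(() => uitoolkit.destroy());

  // Teardown: hide the components, then close the session.
  return function teardown() {
    uitoolkit.hideAllComponents();
    uitoolkit.closeSession(sessionEl);
  };
}
```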

## CDN Usage (No Build Step)

```html
<link rel="stylesheet" href="https://source.zoom.us/uitoolkit/2.3.5-1/videosdk-zoom-ui-toolkit.css" />
<script src="https://source.zoom.us/uitoolkit/2.3.5-1/videosdk-zoom-ui-toolkit.min.umd.js"></script>

<div id="sessionContainer"></div>

<script>
  const uitoolkit = window.UIToolkit;
  
  uitoolkit.joinSession(document.getElementById('sessionContainer'), {
    videoSDKJWT: 'your_jwt',
    sessionName: 'my-session',
    userName: 'User',
    features: ['video', 'audio', 'chat']
  });
</script>
```

## Next.js with basePath

When deploying Next.js under a subpath, set `basePath` and `assetPrefix`:

```typescript
// next.config.ts
const nextConfig = {
  basePath: "/your-app-path",
  assetPrefix: "/your-app-path",
};

export default nextConfig;
```

Include the base path when fetching API routes:

```typescript
fetch('/your-app-path/api/token', { ... })
```
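
A fuller sketch of that call, assuming the token route shown earlier is served at `/api/token` and returns `{ signature }`. `fetchSignature` and its `fetchImpl` parameter are hypothetical; the content-type check is there to surface the "HTML instead of JSON" failure that a missing base path tends to cause.

```javascript
// Hypothetical helper: requests a Video SDK JWT from the app's token route.
async function fetchSignature(basePath, body, fetchImpl = fetch) {
  // Assumption: the route lives at <basePath>/api/token.
  const response = await fetchImpl(`${basePath}/api/token`, {
    method: "POST",
    headers: { "Content-Type": "application/json" },
    body: JSON.stringify(body),
  });

  const contentType = response.headers.get("content-type") ?? "";
  if (!contentType.includes("application/json")) {
    throw new Error("Expected JSON from the token route; check basePath");
  }

  const data = await response.json();
  if (!response.ok) throw new Error(data.error ?? `HTTP ${response.status}`);
  return data.signature;
}
```

For example, `await fetchSignature("/your-app-path", { sessionName: "my-session", role: 0, userName: "User" })` resolves to the value to pass as `videoSDKJWT`.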

## Prerequisites

1. **Zoom Video SDK credentials** from [Zoom Marketplace](https://marketplace.zoom.us/)
2. **React** version compatible with your installed UI Toolkit package (check peer deps; React 18 is common)
3. **Server-side JWT generation** (never expose SDK secret)
4. **Modern browser** with WebRTC support
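
The browser prerequisite can be checked before joining with plain feature detection. This is a rough sketch using standard web APIs rather than anything from the toolkit; `missingWebRtcSupport` is a hypothetical helper, and passing it does not guarantee every toolkit feature will work.

```javascript
// Hypothetical helper: lists the basic WebRTC capabilities the environment lacks.
function missingWebRtcSupport(env = globalThis) {
  const missing = [];
  // Browsers expose camera and microphone access only in secure contexts.
  if (!env.isSecureContext) missing.push("secure context (HTTPS or localhost)");
  if (typeof env.RTCPeerConnection !== "function") missing.push("RTCPeerConnection");
  if (typeof env.navigator?.mediaDevices?.getUserMedia !== "function") {
    missing.push("getUserMedia");
  }
  return missing;
}
```

Call it with no arguments in the browser and show a message instead of joining when the result is not empty.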

## Browser Support

| Browser | Version |
|---------|---------|
| Chrome | 78+ |
| Firefox | 76+ |
| Safari | 14.1+ |
| Edge | 79+ |

## Common Issues

| Issue | Solution |
|-------|----------|
| `peer react@"^18.0.0"` error | Use the React version required by the installed UI Toolkit package (check peer deps; React 18 is common) |
| CSS import TypeScript error | Configure TS/CSS handling (prefer a global `*.css` module declaration); avoid `@ts-ignore` except in throwaway demos |
| Config type error | Type the config object as `any` |
| API returns HTML instead of JSON | Include the Next.js `basePath` in the fetch URL |

## Resources

- **GitHub**: https://github.com/zoom/videosdk-zoom-ui-toolkit-web
- **UI Toolkit Docs**: https://developers.zoom.us/docs/video-sdk/web/ui-toolkit/
- **Auth Endpoint Sample**: https://github.com/zoom/videosdk-auth-endpoint-sample
- **Marketplace**: https://marketplace.zoom.us/

---

## Integrated Index

_This section was migrated from `SKILL.md`._

Complete navigation for all UI Toolkit documentation.

## 📚 Start Here

New to the UI Toolkit? Follow this learning path:

1. **[SKILL.md](SKILL.md)** - Main overview and quick start
2. **[5-Minute Runbook](RUNBOOK.md)** - Preflight checks before deep debugging
3. **Quick Start Guide** - Working code in 5 minutes (see SKILL.md)
4. **JWT Authentication** - Server-side token generation (see SKILL.md)
5. **Choose Your Mode** - Composite vs Components (see SKILL.md)

## 🎯 Core Concepts

Understanding how UI Toolkit works:

- **Composite vs Components** - Two ways to use UI Toolkit (see SKILL.md)
- **UI Toolkit Architecture** - How it wraps Video SDK internally
- **Feature Configuration** - Understanding the `featuresOptions` structure
- **Session Lifecycle** - Join → Active → Leave/Close → Destroy flow
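
The session lifecycle can be sketched as a small state wrapper around the toolkit calls. `createSession` and the state names are hypothetical.

```javascript
// Hypothetical wrapper with states idle, joining, active, closing, destroyed.
function createSession(uitoolkit, container) {
  let state = "idle";

  function destroyOnce() {
    if (state === "destroyed") return;
    uitoolkit.destroy();
    state = "destroyed";
  }

  return {
    get state() {
      return state;
    },
    join(config) {
      if (state !== "idle") throw new Error(`Cannot join while ${state}`);
      state = "joining";
      uitoolkit.joinSession(container, config);
      uitoolkit.onSessionJoined(() => {
        state = "active";
      });
      // Session ended: clean up the UI Toolkit instance.
      uitoolkit.onSessionClosed(() => destroyOnce());
    },
    close() {
      if (state !== "joining" && state !== "active") return; // Nothing to close.
      state = "closing";
      uitoolkit.closeSession(container);
      destroyOnce();
    },
  };
}
```

Guarding on state prevents double joins and repeated close calls when a framework runs setup or cleanup more than once.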

## 📖 Complete Guides

### Getting Started
- **Installation** - NPM install and React 18 setup (see skill.md)
- **Quick Start - Composite** - Full UI in one container (see skill.md)
- **Quick Start - Components** - Individual UI pieces (see skill.md)
- **JWT Authentication** - Server-side token generation (see skill.md)

### Framework Integration
- **React Integration** - Hooks, `useEffect` patterns (see SKILL.md)
- **Vue.js Integration** - Composition API and Options API (see SKILL.md)
- **Angular Integration** - Component lifecycle (see SKILL.md)
- **Next.js Integration** - App Router, Server Components (see SKILL.md)
- **Vanilla JavaScript** - No framework usage (see SKILL.md)

### Advanced Topics
- **Component Lifecycle** - Mount, unmount, cleanup patterns
- **Event Listeners** - React to session events
- **Session Management** - Programmatic control
- **Quality Statistics** - Monitor connection quality
- **Custom Themes** - Theme customization
- **Virtual Backgrounds** - Custom background images

## 📚 API Reference

Complete API documentation:

- **Core Methods** (see SKILL.md)
  - `joinSession()` - Start a video session
  - `closeSession()` - End session and remove UI
  - `destroy()` - Clean up UI Toolkit instance
  - `leaveSession()` - Leave without destroying UI

- **Component Methods** (see SKILL.md)
  - `showControlsComponent()` - Display control bar
  - `showChatComponent()` - Display chat panel
  - `showUsersComponent()` - Display participants list
  - `showSettingsComponent()` - Display settings panel
  - `hideAllComponents()` - Hide all components

- **Event Listeners** (see SKILL.md)
  - `onSessionJoined()` - Session joined successfully
  - `onSessionClosed()` - Session ended
  - `onSessionDestroyed()` - UI Toolkit destroyed
  - `onViewTypeChange()` - View mode changed
  - `on()` - Subscribe to Video SDK events
  - `off()` - Unsubscribe from events

- **Information Methods** (see SKILL.md)
  - `getSessionInfo()` - Get session details
  - `getCurrentUserInfo()` - Get current user
  - `getAllUser()` - Get all participants
  - `getClient()` - Get underlying Video SDK client
  - `version()` - Get version info

- **Control Methods** (see SKILL.md)
  - `changeViewType()` - Switch view mode
  - `mirrorVideo()` - Mirror self video
  - `isSupportCustomLayout()` - Check device support

- **Statistics Methods** (see SKILL.md)
  - `subscribeAudioStatisticData()` - Audio quality stats
  - `subscribeVideoStatisticData()` - Video quality stats
  - `subscribeShareStatisticData()` - Share quality stats

## 🔧 Configuration

- **Feature Configuration** (see SKILL.md)
  - `featuresOptions` structure
  - Audio/Video options
  - Chat, Users, Settings
  - Virtual Background
  - Recording, Captions (paid features)
  - Theme customization
  - View modes

- **Session Configuration** (see SKILL.md)
  - Required: `videoSDKJWT`, `sessionName`, `userName`
  - Optional: `sessionPasscode`, `sessionIdleTimeoutMins`
  - Debug mode
  - Web endpoint
  - Language settings
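
A minimal sketch of enforcing the required session fields before joining. `buildSessionConfig` is a hypothetical helper; the empty `sessionPasscode` default mirrors the Quick Start examples, and the sample values are placeholders.

```javascript
const REQUIRED_KEYS = ["videoSDKJWT", "sessionName", "userName"];

// Hypothetical helper: fails fast on missing required fields, passes the rest through.
function buildSessionConfig(options) {
  const missing = REQUIRED_KEYS.filter((key) => !options[key]);
  if (missing.length > 0) {
    throw new Error(`Missing required config: ${missing.join(", ")}`);
  }
  return { sessionPasscode: "", ...options };
}

const sessionConfig = buildSessionConfig({
  videoSDKJWT: "YOUR_JWT", // Placeholder
  sessionName: "test-session",
  userName: "User",
  sessionIdleTimeoutMins: 40, // Placeholder value
});
```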

## ⚠️ Troubleshooting

### Common Issues
- React 18 peer dependency error
- JWT token invalid
- CSS not loading
- Components not showing
- Session join failures

See: **[troubleshooting/common-issues.md](troubleshooting/common-issues.md)**

### Framework-Specific Issues
- React: SSR, hydration, cleanup
- Vue: Reactivity, lifecycle
- Angular: Module imports, AOT
- Next.js: App Router, basePath

### Session Issues
- Authentication failures
- Connection problems
- Video/audio not working
- Screen share issues

## 📦 Sample Applications

**Official Repositories**:

| Framework | Repository | Key Features |
|-----------|------------|--------------|
| React | [videosdk-zoom-ui-toolkit-react-sample](https://github.com/zoom/videosdk-zoom-ui-toolkit-react-sample) | Hooks, TypeScript |
| Vue.js | [videosdk-zoom-ui-toolkit-vuejs-sample](https://github.com/zoom/videosdk-zoom-ui-toolkit-vuejs-sample) | Composition API |
| Angular | [videosdk-zoom-ui-toolkit-angular-sample](https://github.com/zoom/videosdk-zoom-ui-toolkit-angular-sample) | Services, Guards |
| JavaScript | [videosdk-zoom-ui-toolkit-javascript-sample](https://github.com/zoom/videosdk-zoom-ui-toolkit-javascript-sample) | Vanilla JS |
| Auth Endpoint | [videosdk-auth-endpoint-sample](https://github.com/zoom/videosdk-auth-endpoint-sample) | Node.js JWT |

## 🌐 External Resources

- **Official Documentation**: https://developers.zoom.us/docs/video-sdk/web/ui-toolkit/
- **API Reference**: https://marketplacefront.zoom.us/sdk/uitoolkit/web/
- **NPM Package**: https://www.npmjs.com/package/@zoom/videosdk-zoom-ui-toolkit
- **Marketplace**: https://marketplace.zoom.us/
- **Developer Forum**: https://devforum.zoom.us/
- **Live Demo**: https://sdk.zoom.com/videosdk-uitoolkit
- **Changelog**: https://developers.zoom.us/changelog/ui-toolkit/web/

## 🎓 Learning Path

### Beginner
1. Read [SKILL.md](SKILL.md) overview
2. Follow Quick Start - Composite
3. Generate JWT on server
4. Join your first session
5. Explore available features

### Intermediate
1. Try Component Mode
2. Add event listeners
3. Customize theme
4. Add virtual backgrounds
5. Integrate with your framework

### Advanced
1. Access underlying Video SDK
2. Subscribe to quality statistics
3. Handle all edge cases
4. Implement custom layouts
5. Build production-ready app

## 📋 Quick Reference Card

### Minimal Working Example

```javascript
import uitoolkit from "@zoom/videosdk-zoom-ui-toolkit";
import "@zoom/videosdk-ui-toolkit/dist/videosdk-zoom-ui-toolkit.css";

const config = {
  videoSDKJWT: "YOUR_JWT",
  sessionName: "test-session",
  userName: "User",
  featuresOptions: {
    video: { enable: true },
    audio: { enable: true }
  }
};

uitoolkit.joinSession(document.getElementById("container"), config);
uitoolkit.onSessionJoined(() => console.log("Joined"));
uitoolkit.onSessionClosed(() => uitoolkit.destroy());
```

### Must-Remember Rules

1. ✅ **Always** generate JWT server-side
2. ✅ **Always** call `destroy()` on cleanup
3. ✅ **Always** use React 18 (not 17/19)
4. ✅ **Always** import CSS file
5. ❌ **Never** expose SDK secret client-side
6. ❌ **Never** skip `onSessionClosed` cleanup
7. ❌ **Never** call components before `joinSession`

## 📞 Support

- **Developer Forum**: https://devforum.zoom.us/
- **Developer Support**: https://developers.zoom.us/support/
- **Premier Support**: https://explore.zoom.us/en/support-plans/developer/

## Environment Variables

- See [references/environment-variables.md](references/environment-variables.md) for standardized `.env` keys and where to find each value.
