# Zoom UI Toolkit (Video SDK) Environment Variables

## Standard `.env` keys

| Variable | Required | Used for | Where to find |
| --- | --- | --- | --- |
| `ZOOM_VIDEO_SDK_KEY` | Yes | Video SDK identity for token generation | Zoom Marketplace -> Video SDK app -> App Credentials |
| `ZOOM_VIDEO_SDK_SECRET` | Yes | Server-side token/signature generation | Zoom Marketplace -> Video SDK app -> App Credentials |
| `ZOOM_UI_TOOLKIT_BASE_URL` | Optional | App base URL used by your token service | Set to your deployed app origin |
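
A minimal sketch of how a token service might read these keys and fail early when a required one is missing. It assumes the `.env` values are already loaded into the process environment; `VideoSdkConfig` and `load_config` are hypothetical names, not part of any Zoom library.

```python
import os
from dataclasses import dataclass, field
from typing import Mapping, Optional


# Hypothetical container for the keys listed in the table.
@dataclass(frozen=True)
class VideoSdkConfig:
    key: str
    secret: str = field(repr=False)  # omitted from repr() so logging the config does not print it
    base_url: Optional[str] = None


# Hypothetical helper; assumes .env is already loaded into the environment.
def load_config(env: Mapping[str, str] = os.environ) -> VideoSdkConfig:
    required = ("ZOOM_VIDEO_SDK_KEY", "ZOOM_VIDEO_SDK_SECRET")
    # Treat unset and empty values the same way.
    missing = [name for name in required if not env.get(name)]
    if missing:
        raise RuntimeError("Missing required variables: " + ", ".join(missing))
    return VideoSdkConfig(
        key=env["ZOOM_VIDEO_SDK_KEY"],
        secret=env["ZOOM_VIDEO_SDK_SECRET"],
        base_url=env.get("ZOOM_UI_TOOLKIT_BASE_URL") or None,  # optional
    )
```

Calling `load_config()` once at startup surfaces a missing credential at deploy time instead of on the first token request.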

## Runtime-only values

- `VIDEO_SDK_JWT`

Generate this token server-side at request time, keep it short-lived, and return it to the browser. It does not belong in `.env`.
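
A minimal sketch of server-side token generation, using only the standard library to sign an HS256 JWT with the claim names `app_key`, `tpc`, `role_type`, and `version` and a two-hour lifetime; `make_video_sdk_jwt` and `b64url` are hypothetical helpers.

```python
import base64
import hashlib
import hmac
import json
import time


# Hypothetical helper: base64url without padding, as JWT segments require.
def b64url(data: bytes) -> str:
    return base64.urlsafe_b64encode(data).rstrip(b"=").decode("ascii")


# Hypothetical helper: returns a value to send to the browser as VIDEO_SDK_JWT.
def make_video_sdk_jwt(
    key: str,
    secret: str,
    session_name: str,
    role_type: int = 0,       # 0 = participant, 1 = host
    ttl_seconds: int = 7200,  # 2 hours
) -> str:
    issued_at = int(time.time())
    header = {"alg": "HS256", "typ": "JWT"}
    payload = {
        "app_key": key,
        "tpc": session_name,
        "role_type": role_type,
        "version": 1,
        "iat": issued_at,
        "exp": issued_at + ttl_seconds,
    }
    # Sign "<header>.<payload>"; the secret is the HMAC key and never enters the token.
    signing_input = ".".join(
        b64url(json.dumps(part, separators=(",", ":")).encode("utf-8"))
        for part in (header, payload)
    )
    signature = hmac.new(
        secret.encode("utf-8"), signing_input.encode("ascii"), hashlib.sha256
    ).digest()
    return signing_input + "." + b64url(signature)
```

Pass `ZOOM_VIDEO_SDK_KEY` and `ZOOM_VIDEO_SDK_SECRET` as `key` and `secret`. The payload is signed but not encrypted, so the browser can read every claim; in production, a maintained JWT library is likely a better fit than hand-rolled signing.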

## Notes

- UI Toolkit relies on Video SDK authentication. Anyone holding `ZOOM_VIDEO_SDK_SECRET` can sign tokens for your app, so keep it off the client.
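
One way to check this rule is to scan the built client assets for the secret before deploying. This is a sketch that assumes the client build output lives in a single directory; `find_secret_leaks` is a hypothetical helper, and it only catches the secret when it appears verbatim.

```python
from pathlib import Path
from typing import List


# Hypothetical helper; assumes build_dir holds everything shipped to the browser.
def find_secret_leaks(build_dir: str, secret: str) -> List[Path]:
    if not secret:
        # An empty value would match every file.
        raise ValueError("secret must not be empty")
    needle = secret.encode("utf-8")
    # Compare raw bytes so binary assets do not cause decoding errors.
    return sorted(
        path
        for path in Path(build_dir).rglob("*")
        if path.is_file() and needle in path.read_bytes()
    )
```

A CI step could call it with the value of `ZOOM_VIDEO_SDK_SECRET` and fail the build when the returned list is not empty.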
