# Common Issues

Quick diagnostics for the Zoom Video SDK UI Toolkit (Web).

## CSS Not Loading / UI Looks Unstyled

**Fix**:
- Import the toolkit CSS:
  - `@zoom/videosdk-ui-toolkit/dist/videosdk-zoom-ui-toolkit.css`
- If you use a bundler or framework (Vite, Next.js), verify that it processes CSS imports.
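
A minimal sketch of the import, assuming a bundler that handles CSS side-effect imports. The file name `src/main.ts` is hypothetical; the stylesheet path is the one listed in this section, so confirm it exists in your installed version under `node_modules`.

```typescript
// src/main.ts (hypothetical entry module)
// Side-effect import: no bindings, the bundler only adds the stylesheet to the page.
import "@zoom/videosdk-ui-toolkit/dist/videosdk-zoom-ui-toolkit.css";
```

If the UI is still unstyled, check in the browser dev tools whether the toolkit's rules reached the page at all.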

## SSR / Next.js Errors ("window is not defined")

**Fix**:
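- Load the UI Toolkit only in the browser, using a dynamic import inside a client component. Next.js also prerenders client components on the server, so a top-level static import still runs where `window` is undefined.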
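
One way to keep the import off the server is a small guard around the dynamic import. This is a sketch: `createClientLoader` is a hypothetical helper, not part of the toolkit or of Next.js.

```typescript
// Hypothetical helper: wraps a dynamic import so it only runs in the browser.
function createClientLoader<T>(load: () => Promise<T>): () => Promise<T> | null {
  let cached: Promise<T> | null = null;
  return () => {
    // During server rendering there is no `window`, so skip the import entirely.
    if (typeof window === "undefined") return null;
    // Reuse the first promise so repeated calls share a single load.
    if (cached === null) cached = load();
    return cached;
  };
}
```

You would create the loader with `createClientLoader(() => import("@zoom/videosdk-zoom-ui-toolkit"))` and call it from a `useEffect` in a `"use client"` component.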

## Session Doesn't Join

**Common causes**:
- Missing or invalid `videoSDKJWT`
- Expired JWT
- Meeting SDK credentials/signature used instead of Video SDK credentials/JWT
- Session name or passcode mismatch
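
Most of these causes can be spotted by decoding the token payload before joining. The sketch below is a hypothetical `diagnoseJwt` helper; it assumes a Video SDK JWT carries the session name in a `tpc` claim, which you should confirm against Zoom's Video SDK authorization docs.

```typescript
// Hypothetical helper: decodes the payload only, it does NOT verify the signature.
function diagnoseJwt(
  token: string,
  sessionName: string,
  nowSec: number = Math.floor(Date.now() / 1000),
): string[] {
  const parts = token.split(".");
  if (parts.length !== 3) return ["missing or malformed token"];

  let parsed: unknown;
  try {
    // Convert base64url to base64, then decode the bytes as UTF-8 JSON.
    const base64 = parts[1].replace(/-/g, "+").replace(/_/g, "/");
    const bytes = Uint8Array.from(atob(base64), (c) => c.charCodeAt(0));
    parsed = JSON.parse(new TextDecoder().decode(bytes));
  } catch {
    return ["payload is not base64url-encoded JSON"];
  }
  if (typeof parsed !== "object" || parsed === null) {
    return ["payload is not a JSON object"];
  }

  const claims = parsed as Record<string, unknown>;
  const problems: string[] = [];
  if (typeof claims.exp !== "number") problems.push("no exp claim");
  else if (claims.exp <= nowSec) problems.push("token expired");
  if (typeof claims.iat === "number" && claims.iat > nowSec) {
    problems.push("iat is in the future (clock skew?)");
  }
  // Assumption: Video SDK tokens name the session in `tpc`.
  if (!("tpc" in claims)) problems.push("no tpc claim (Meeting SDK signature?)");
  else if (claims.tpc !== sessionName) problems.push("session name mismatch");
  return problems;
}
```

An empty result does not prove the token is valid: a wrong signing secret or a wrong passcode will not show up in the payload.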

**Fix**:
- Generate the JWT server-side, keep its TTL short, and check for clock skew on the signing server.
- Log the join errors that the toolkit callbacks surface.
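
A minimal server-side signing sketch for Node.js. The function name and the 30-second backdate are illustrative choices; the TTL is two hours, and the token uses HS256 and the Video SDK claim names (`app_key`, `tpc`, `role_type`, `version`).

```typescript
import { createHmac } from "node:crypto";

// Hypothetical helper: run on the server only, never ship the SDK secret to the browser.
function signVideoSdkJwt(
  sdkKey: string,
  sdkSecret: string,
  sessionName: string,
  roleType: 0 | 1, // 1 = host, 0 = participant.
  nowSec: number = Math.floor(Date.now() / 1000),
): string {
  const iat = nowSec - 30; // Backdate slightly to tolerate small clock skew.
  const exp = iat + 60 * 60 * 2; // TTL: two hours after `iat`.

  const encode = (value: object): string =>
    Buffer.from(JSON.stringify(value)).toString("base64url");

  const header = encode({ alg: "HS256", typ: "JWT" });
  // Claim names expected by the Video SDK.
  const payload = encode({
    app_key: sdkKey,
    tpc: sessionName,
    role_type: roleType,
    version: 1,
    iat,
    exp,
  });

  const unsigned = `${header}.${payload}`;
  const signature = createHmac("sha256", sdkSecret).update(unsigned).digest("base64url");
  return `${unsigned}.${signature}`;
}
```

Return the result from an authenticated endpoint and pass it to the client as `videoSDKJWT`, using the same session name on both sides.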

## UI Renders Blank / Cropped

**Common cause**: The container collapses to zero height (typical in flex layouts).

**Fix**:
- Give the container an explicit height (for example, `height: 100vh`).
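
To confirm this is the cause, you can measure the container before mounting the toolkit. `ensureHeight` and `SizedElement` are hypothetical names; any `HTMLElement` satisfies the interface.

```typescript
// Hypothetical minimal shape: the two HTMLElement members this check uses.
interface SizedElement {
  readonly clientHeight: number;
  readonly style: { height: string };
}

// Hypothetical helper: returns true if it had to apply the fallback height.
function ensureHeight(container: SizedElement): boolean {
  if (container.clientHeight > 0) return false;
  console.warn("UI Toolkit container has zero height, falling back to 100vh");
  container.style.height = "100vh";
  return true;
}
```

Treat this as a diagnostic: once it confirms the cause, a stylesheet rule on the container is the cleaner permanent fix.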

## "I Need Granular UI Components"

**Reality**: The UI Toolkit is optimized for shipping a prebuilt UI quickly. It's not meant to expose every internal tile or control as a first-class primitive.

**Fix**:
- If you need a fully custom layout, use the raw **Zoom Video SDK** and build your own UI.
