# Video SDK 5-Minute Preflight Runbook

Use this before deep debugging. It catches the most common Video SDK failures fast.

## Skill Doc Standard Note

- The standard agent-skill entrypoint is `SKILL.md`.
- This runbook is a recommended operational convention, not a required skill file.
- In larger skill docs, `SKILL.md` also serves as the conventional navigation entry.

## 1) Confirm Product Choice

- Video SDK is for custom video experiences; it does not provide the Zoom Meeting UI.
- If you expect native Zoom meeting UI behavior, use Meeting SDK instead.

## 2) Confirm Lifecycle Order

Required order:

1. `createClient()` on the SDK entry object
2. `init()` on the client
3. `join()` on the client
4. `getMediaStream()` on the client
5. `startAudio()` / `startVideo()` on the returned stream

Calling stream APIs before `join()` has resolved causes silent failures.
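
A minimal sketch of this order, assuming `ZoomVideo` is the SDK entry object passed in by the caller. The helper name `startSession`, the `init()` arguments, and the `join(topic, token, userName)` argument order are assumptions; check them against your SDK version.

```javascript
// Hypothetical helper: runs the lifecycle steps strictly in sequence.
async function startSession(ZoomVideo, { topic, token, userName }) {
  const client = ZoomVideo.createClient();

  // Assumption: locale and asset-source arguments for init().
  await client.init("en-US", "Global");

  // Await join() so no stream API runs before the session exists.
  // Assumption: argument order is (topic, token, userName).
  await client.join(topic, token, userName);

  // Fetch the stream only after join() has resolved.
  const stream = client.getMediaStream();
  await stream.startAudio();
  await stream.startVideo();

  return { client, stream };
}
```

Browsers may block audio that starts without a user gesture, so calling this from a click handler is the safer default.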

## 3) Confirm Token Generation

- Generate the JWT server-side so the signing secret never reaches the client.
- Validate the `app_key`, `role_type`, `tpc`, `iat`, and `exp` claims.
- Ensure the topic claim (`tpc`) matches the topic clients pass to `join()`.
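
One way a Node.js backend might build these claims is sketched here. HS256 signing, the extra `version: 1` claim, the two-hour lifetime, and the names `signVideoSdkJwt`, `sdkKey`, and `sdkSecret` are assumptions; confirm them against the current Video SDK auth docs.

```javascript
const { createHmac } = require("crypto");

// Hypothetical server-side helper; never ship sdkSecret to the browser.
function signVideoSdkJwt({ sdkKey, sdkSecret, topic, roleType, ttlSeconds = 7200, nowMs = Date.now() }) {
  const iat = Math.floor(nowMs / 1000); // JWT timestamps are in seconds
  const header = { alg: "HS256", typ: "JWT" }; // Assumption: HMAC-SHA256
  const payload = {
    app_key: sdkKey,
    role_type: roleType,
    tpc: topic, // must equal the topic passed to join()
    version: 1, // Assumption: not in the claim list above
    iat,
    exp: iat + ttlSeconds, // Assumption: two-hour default lifetime
  };

  const encode = (obj) => Buffer.from(JSON.stringify(obj)).toString("base64url");
  const signingInput = `${encode(header)}.${encode(payload)}`;
  const signature = createHmac("sha256", sdkSecret).update(signingInput).digest("base64url");
  return `${signingInput}.${signature}`;
}
```

Returning the topic alongside the token and having clients join with that exact value removes one source of `tpc` mismatches.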

## 4) Confirm Rendering Pattern

- Attach and detach participant video in response to SDK events.
- Handle user join/leave events and peer video state changes.
- Do not assume remote video renders automatically; your code must attach it.
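
A rough sketch of this pattern, called after `join()` resolves. The event names (`peer-video-state-change`, `user-added`, `user-removed`), their payload shapes, `attachVideo`/`detachVideo`, `getAllUser`, `getCurrentUserInfo`, and `bVideoOn` are assumptions about the web SDK; `wireRemoteVideo` is a hypothetical name.

```javascript
// Hypothetical helper. Assumption: SDK method, event, and field names below.
function wireRemoteVideo(client, stream, container, quality) {
  const selfId = client.getCurrentUserInfo().userId;
  const players = new Map(); // userId -> Promise of the element (null on failure)

  function attach(userId) {
    if (userId === selfId || players.has(userId)) return; // skip self and duplicates
    const pending = stream
      .attachVideo(userId, quality)
      .then((element) => {
        container.appendChild(element);
        return element;
      })
      .catch((err) => {
        console.error("attach failed", userId, err);
        if (players.get(userId) === pending) players.delete(userId); // allow a retry
        return null;
      });
    players.set(userId, pending);
  }

  async function detach(userId) {
    const pending = players.get(userId);
    if (!pending) return;
    players.delete(userId);
    const element = await pending; // let an in-flight attach finish first
    if (!element) return;
    try {
      await stream.detachVideo(userId);
    } catch (err) {
      console.error("detach failed", userId, err);
    } finally {
      element.remove(); // always clear the DOM node
    }
  }

  client.on("peer-video-state-change", ({ action, userId }) => {
    if (action === "Start") attach(userId);
    else if (action === "Stop") detach(userId);
  });
  client.on("user-added", (users) => {
    users.filter((u) => u.bVideoOn).forEach((u) => attach(u.userId));
  });
  client.on("user-removed", (users) => users.forEach((u) => detach(u.userId)));

  // Cover participants whose video was already on before this client joined.
  client.getAllUser().filter((u) => u.bVideoOn).forEach((u) => attach(u.userId));
}
```

Storing the pending promise, not just the element, keeps a quick start/stop sequence from leaving an orphaned player in the DOM.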

## 5) Confirm Delivery Method

- The SDK entry object differs by delivery method: `ZoomVideo` for npm, `WebVideoSDK.default` for CDN.
- In CDN/module setups, guard against load races where app code runs before the SDK script has loaded.
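
One possible guard for the CDN case is to poll for the global before using it. The name `waitForVideoSdk` and the timeout and interval values are illustrative assumptions.

```javascript
// Hypothetical helper: resolves once the CDN global is usable, rejects on timeout.
// Assumption: 10 s timeout and 50 ms poll interval are reasonable defaults.
function waitForVideoSdk(scope = globalThis, { timeoutMs = 10000, intervalMs = 50 } = {}) {
  const deadline = Date.now() + timeoutMs;
  return new Promise((resolve, reject) => {
    const poll = () => {
      const sdk = scope.WebVideoSDK?.default;
      if (typeof sdk?.createClient === "function") {
        resolve(sdk);
      } else if (Date.now() >= deadline) {
        reject(new Error("WebVideoSDK.default did not load in time"));
      } else {
        setTimeout(poll, intervalMs);
      }
    };
    poll();
  });
}
```

Writing `const ZoomVideo = await waitForVideoSdk();` gives CDN code the same entry name as the npm path and turns a silent race into an explicit error.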

## 6) Quick Probes

- The signature endpoint returns a JWT with a valid payload.
- Two users can join the same `topic`.
- `startAudio()` and `startVideo()` succeed.
- Browser logs show no mixed-content or CORS blocking.

### Copy/Paste Validation Commands

```bash
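# Report an error if the app's base URL is not set
: "${VIDEO_SDK_BASE_URL:?Set VIDEO_SDK_BASE_URL to the base URL of your app}"

# 1) Verify the signature/token endpoint responds (GET; a POST-only route may return 404/405)
curl -sS -i "$VIDEO_SDK_BASE_URL/api/signature"

# 2) Verify the app page is reachable
curl -sS -i "$VIDEO_SDK_BASE_URL"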
```

Expected: JSON from the token endpoint and HTML from the app route.
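
A JSON response alone does not prove the token is well-formed. This sketch (Node.js 18+ for the built-in `fetch`) decodes the payload and lists missing claims, assuming the endpoint answers GET and returns the token in a `signature` field; `probeSignature` is a hypothetical name.

```javascript
const REQUIRED_CLAIMS = ["app_key", "role_type", "tpc", "iat", "exp"];

// Hypothetical probe: checks token shape and claims; it does not verify the signature.
async function probeSignature(baseUrl, fetchFn = fetch) {
  const res = await fetchFn(`${baseUrl}/api/signature`); // Assumption: GET route
  if (!res.ok) throw new Error(`signature endpoint returned HTTP ${res.status}`);

  const body = await res.json();
  const parts = String(body.signature).split("."); // Assumption: field name
  if (parts.length !== 3) throw new Error("response does not contain a three-part JWT");

  const payload = JSON.parse(Buffer.from(parts[1], "base64url").toString("utf8"));
  const missing = REQUIRED_CLAIMS.filter((claim) => !(claim in payload));
  return { payload, missing };
}
```

For example, `probeSignature(process.env.VIDEO_SDK_BASE_URL).then(console.log)` should report an empty `missing` list.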

## 7) Fast Decision Tree

- **No media stream** -> check lifecycle order (call `getMediaStream()` only after `join()` resolves).
- **Only local video works** -> check that the event-driven remote attach flow is wired up.
- **Join auth errors** -> check for mismatched JWT claims or an expired token.
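
For the join-auth branch, a quick Node.js comparison of the token against the values the client actually uses can narrow the cause. `diagnoseJoinAuth` and the milliseconds heuristic are illustrative assumptions, and the check does not verify the signature.

```javascript
// Hypothetical triage helper: returns likely causes of a join auth error.
function diagnoseJoinAuth(token, { topic, appKey, nowMs = Date.now() }) {
  const claims = JSON.parse(Buffer.from(token.split(".")[1], "base64url").toString("utf8"));
  const nowSec = Math.floor(nowMs / 1000);
  const problems = [];

  if (claims.tpc !== topic) problems.push("tpc does not match the join topic");
  if (claims.app_key !== appKey) problems.push("app_key does not match the expected key");

  // Assumption: values above 1e11 are milliseconds, not the seconds JWTs use.
  if (claims.iat > 1e11 || claims.exp > 1e11) {
    problems.push("iat/exp look like milliseconds");
  } else if (claims.exp <= nowSec) {
    problems.push("token is expired");
  }
  return problems;
}
```

An empty result points away from these claims and toward other causes, such as a wrong signing secret.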

## 8) SDK Selection Guardrail

- Use Video SDK for custom video sessions whose UI you design.
- Use Meeting SDK to embed the native Zoom meeting experience.

## 9) Wrong-Path Detector (SDK vs REST/Meeting SDK)

- If the implementation asks for `meetingNumber` or uses `join_url`, you are not in the Video SDK flow.
- If the implementation creates resources via `/v2/meetings` for the join flow, you are on the REST/Meeting SDK path.
- A Video SDK MVP requires a Video SDK JWT, `client.join(topic, ...)`, and the media stream lifecycle.
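
These signals can be approximated with a plain text scan of the source. The sketch is a heuristic under that assumption (it also matches comments and unrelated code), and `detectWrongPath` is a hypothetical name.

```javascript
// Markers that suggest the Meeting SDK or REST path instead of Video SDK.
const WRONG_PATH_MARKERS = [
  { label: "meetingNumber", pattern: /\bmeetingNumber\b/ },
  { label: "join_url", pattern: /\bjoin_url\b/ },
  { label: "/v2/meetings", pattern: /\/v2\/meetings\b/ },
];

// Hypothetical helper: returns each marker hit with its 1-based line number.
function detectWrongPath(source) {
  return source.split("\n").flatMap((text, index) =>
    WRONG_PATH_MARKERS
      .filter(({ pattern }) => pattern.test(text))
      .map(({ label }) => ({ line: index + 1, label }))
  );
}
```

Treat any hit in the join flow as a prompt to re-check the product choice, not as proof of a bug.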
