---
name: build-zoom-video-sdk-app
description: Reference skill for Zoom Video SDK. Use after routing to a custom-session workflow when the user needs full control over the video experience rather than an actual Zoom meeting.
triggers:
  - "custom video"
  - "video sdk"
  - "build video app"
  - "video session"
  - "video chat"
  - "video call"
  - "video conferencing"
  - "custom video ui"
  - "twitter spaces"
  - "clubhouse alternative"
  - "audio-only room"
  - "screen sharing"
  - "virtual background"
  - "native video sdk"
---

# /build-zoom-video-sdk-app

Background reference for fully custom video-session products. Prefer `plan-zoom-product` first when the boundary between Meeting SDK and Video SDK is still unclear.

Build custom video experiences powered by Zoom's infrastructure.

## Hard Routing Guardrail (Read First)

- If the user asks for custom real-time video app behavior (topic/session join, custom rendering, attach/detach), route to Video SDK.
- Do not switch to REST meeting endpoints for Video SDK join flows.
- Video SDK does not use Meeting IDs, `join_url`, or Meeting SDK join payload fields (`meetingNumber`, `passWord`).
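
One way to enforce these rules in app code is a small guard in front of `join()`. This is a minimal sketch: `toVideoSdkJoinArgs` and the shape of `config` are hypothetical, while the rejected field names and the argument order come from this page.

```javascript
// Fields that belong to Meeting SDK or REST meeting flows, not Video SDK.
const MEETING_ONLY_FIELDS = ['meetingNumber', 'passWord', 'join_url'];

// Hypothetical helper (not part of the SDK): validates a config object and
// returns positional arguments in client.join() order.
function toVideoSdkJoinArgs(config) {
  const misplaced = MEETING_ONLY_FIELDS.filter((field) => field in config);
  if (misplaced.length > 0) {
    throw new Error(`Meeting fields in Video SDK join: ${misplaced.join(', ')}`);
  }
  const { topic, signature, userName, password } = config;
  return [topic, signature, userName, password];
}
```

Usage would look like `await client.join(...toVideoSdkJoinArgs(config))`, so a payload copied from a Meeting SDK flow fails loudly before it reaches the SDK.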

## Meeting SDK vs Video SDK

| Feature | Meeting SDK | Video SDK |
|---------|-------------|-----------|
| UI | Default Zoom UI or Custom UI | **Fully custom UI** (you build it) |
| Experience | Zoom meetings | Video sessions |
| Branding | Limited customization | **Full branding control** |
| Features | Full Zoom features | Core video features |

## UI Options (Web)

Video SDK gives you **full control over the UI**:

| Option | Description |
|--------|-------------|
| **UI Toolkit** | Pre-built React components (low-code) |
| **Custom UI** | Build your own UI using the SDK APIs |

## Prerequisites

- Zoom Video SDK credentials (SDK Key and Secret) from Marketplace
- Web development environment

> **Need help with OAuth or signatures?** See the **[zoom-oauth](../oauth/SKILL.md)** skill for authentication flows.

> **Need pre-join diagnostics on web?** Use **[probe-sdk](../probe-sdk/SKILL.md)** before Video SDK `join()` to reduce first-minute failures.

> **Start troubleshooting fast:** Use the **[5-Minute Runbook](RUNBOOK.md)** before deep debugging.

## Quick Start (Web)

### NPM Usage (Bundler like Vite/Webpack)

```javascript
import ZoomVideo from '@zoom/videosdk';

const client = ZoomVideo.createClient();
await client.init('en-US', 'Global', { patchJsMedia: true });
// Your app supplies these values; signature is the Video SDK JWT from your backend
await client.join(topic, signature, userName, password);

// IMPORTANT: getMediaStream() ONLY works AFTER join()
const stream = client.getMediaStream();
await stream.startVideo();
await stream.startAudio();
```

### CDN Usage (No Bundler)

> **WARNING: Ad blockers block `source.zoom.us`**. Self-host the SDK to avoid issues.

```bash
# Download SDK locally (curl -o does not create the target directory by default)
mkdir -p js
curl "https://source.zoom.us/videosdk/zoom-video-1.12.0.min.js" -o js/zoom-video-sdk.min.js
```

```html
<script src="js/zoom-video-sdk.min.js"></script>
```

```javascript
// CDN exports as WebVideoSDK, NOT ZoomVideo
// Must use .default property
const ZoomVideo = WebVideoSDK.default;
const client = ZoomVideo.createClient();

await client.init('en-US', 'Global', { patchJsMedia: true });
// Your app supplies these values; signature is the Video SDK JWT from your backend
await client.join(topic, signature, userName, password);

// IMPORTANT: getMediaStream() ONLY works AFTER join()
const stream = client.getMediaStream();
await stream.startVideo();
await stream.startAudio();
```

### ES Module with CDN (Race Condition Fix)

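When using `<script type="module">` with the CDN build, the `WebVideoSDK` global may not be defined yet when your module runs (for example, if the SDK script loads with `async` or is injected dynamically). Wait for it first: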

```javascript
// Wait for SDK to load before using
function waitForSDK(timeout = 10000) {
  return new Promise((resolve, reject) => {
    if (typeof WebVideoSDK !== 'undefined') {
      resolve();
      return;
    }
    const start = Date.now();
    const check = setInterval(() => {
      if (typeof WebVideoSDK !== 'undefined') {
        clearInterval(check);
        resolve();
      } else if (Date.now() - start > timeout) {
        clearInterval(check);
        reject(new Error('SDK failed to load'));
      }
    }, 100);
  });
}

// Usage
await waitForSDK();
const ZoomVideo = WebVideoSDK.default;
const client = ZoomVideo.createClient();
```

## SDK Lifecycle (CRITICAL ORDER)

The SDK has a strict lifecycle. Calling these steps out of order causes silent failures.

```
1. Create client:     client = ZoomVideo.createClient()
2. Initialize:        await client.init('en-US', 'Global', options)
3. Join session:      await client.join(topic, signature, userName, password)
4. Get stream:        stream = client.getMediaStream()  ← ONLY AFTER JOIN
5. Start media:       await stream.startVideo() / await stream.startAudio()
```

**Common Mistake (Silent Failure):**

```javascript
// ❌ WRONG: Getting stream before joining
const client = ZoomVideo.createClient();
await client.init('en-US', 'Global');
const stream = client.getMediaStream();  // Returns undefined!
await client.join(...);

// ✅ CORRECT: Get stream after joining
const client = ZoomVideo.createClient();
await client.init('en-US', 'Global');
await client.join(...);
const stream = client.getMediaStream();  // Works!
```
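
Wrapping the five steps in one function keeps callers from reordering them. A minimal sketch, assuming a hypothetical `startSession` wrapper; the SDK calls are the ones listed above, and `ZoomVideo` is passed in so the same code works for both NPM and CDN builds.

```javascript
// Hypothetical wrapper (not part of the SDK) that runs the lifecycle in order.
async function startSession(ZoomVideo, { topic, signature, userName, password }) {
  const client = ZoomVideo.createClient();                        // 1. create
  await client.init('en-US', 'Global', { patchJsMedia: true });   // 2. init
  await client.join(topic, signature, userName, password);        // 3. join

  const stream = client.getMediaStream();                         // 4. only after join
  if (!stream) {
    // Turn the silent failure into an explicit error.
    throw new Error('getMediaStream() returned nothing after join()');
  }

  await stream.startVideo();                                      // 5. start media
  await stream.startAudio();
  return { client, stream };
}
```

Because `stream` is only returned after `join()` resolves, UI code cannot get hold of it too early.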

## Video Rendering (Event-Driven)

**The SDK is event-driven.** You must listen for participant events and attach or detach each video element as its state changes.

### Use `attachVideo()` NOT `renderVideo()`

```javascript
import { VideoQuality } from '@zoom/videosdk';

// Start your camera
await stream.startVideo();

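// Attach video - returns an element to append to the DOM
// container should be a <video-player-container> element
const { userId } = client.getCurrentUserInfo();
const element = await stream.attachVideo(userId, VideoQuality.Video_360P);
container.appendChild(element);

// Detach when done, then remove the element from the DOM
await stream.detachVideo(userId);
element.remove();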
```

### Required Events

```javascript
// When another participant's video turns on/off
client.on('peer-video-state-change', async (payload) => {
  const { action, userId } = payload;
  if (action === 'Start') {
    const el = await stream.attachVideo(userId, VideoQuality.Video_360P);
    container.appendChild(el);
  } else {
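    // detachVideo() resolves with the detached element(s); remove them from the DOM
    const detached = await stream.detachVideo(userId);
    [detached].flat().forEach((el) => el.remove());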
  }
});

// When participants join/leave
client.on('user-added', (payload) => { /* check bVideoOn */ });
client.on('user-removed', (payload) => { stream.detachVideo(payload.userId); });
```
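
Events only report changes, so participants whose cameras were already on when you joined need a one-time pass, and overlapping events can try to attach the same user twice. The sketch below handles both. `createVideoRenderer` is a hypothetical helper, and it assumes `client.getAllUser()` returns participants with `userId` and `bVideoOn`; confirm that against your SDK version.

```javascript
// Hypothetical helper (not part of the SDK) that keeps one tile per user.
function createVideoRenderer(client, stream, container, quality) {
  const tiles = new Map(); // userId -> Promise resolving to the attached element

  function show(userId) {
    if (!tiles.has(userId)) {
      const pending = stream.attachVideo(userId, quality).then((el) => {
        container.appendChild(el);
        return el;
      });
      // Store the promise immediately so concurrent calls share one attach.
      tiles.set(userId, pending);
      // Forget failed attaches so a later event can retry.
      pending.catch(() => {
        if (tiles.get(userId) === pending) tiles.delete(userId);
      });
    }
    return tiles.get(userId);
  }

  async function hide(userId) {
    const pending = tiles.get(userId);
    if (!pending) return; // nothing attached for this user
    tiles.delete(userId);
    const el = await pending;
    await stream.detachVideo(userId);
    el.remove();
  }

  // Assumption: getAllUser() lists current participants with a bVideoOn flag.
  function showExisting() {
    const withVideo = client.getAllUser().filter((user) => user.bVideoOn);
    return Promise.all(withVideo.map((user) => show(user.userId)));
  }

  return { show, hide, showExisting };
}
```

Call `showExisting()` once after `join()`, then call `show` and `hide` from the event handlers.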

See [web/references/web.md](web/references/web.md) for complete event handling patterns.

## Key Concepts

| Concept | Description |
|---------|-------------|
| Session | Video session (not a meeting) |
| Topic | Session identifier (any string you choose) |
| Signature | JWT, generated on your backend, that authorizes the join |
| MediaStream | Audio/video stream control |
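
To make the signature concrete, here is a minimal Node.js sketch of an HS256 JWT built with the standard `crypto` module. `createVideoSdkSignature` is a hypothetical name, and the claim names (`app_key`, `tpc`, `role_type`, `version`), role values, and two-hour lifetime are assumptions to verify against [references/authorization.md](references/authorization.md).

```javascript
const { createHmac } = require('crypto');

// JSON-encode a value, then base64url-encode it as a JWT segment.
const encodeSegment = (value) =>
  Buffer.from(JSON.stringify(value)).toString('base64url');

// Hypothetical helper. Server-side only: the SDK Secret must never reach the browser.
function createVideoSdkSignature(sdkKey, sdkSecret, topic, roleType, now = Date.now()) {
  const iat = Math.floor(now / 1000) - 30; // backdate slightly for clock skew
  const header = { alg: 'HS256', typ: 'JWT' };
  // Assumed claim names and values; confirm against the authorization reference.
  const payload = {
    app_key: sdkKey,
    tpc: topic,          // assumed to match the topic passed to client.join()
    role_type: roleType, // assumed: 1 = host, 0 = participant
    version: 1,
    iat,
    exp: iat + 2 * 60 * 60,
  };
  const unsigned = `${encodeSegment(header)}.${encodeSegment(payload)}`;
  const mac = createHmac('sha256', sdkSecret).update(unsigned).digest('base64url');
  return `${unsigned}.${mac}`;
}
```

In production, a maintained JWT library is usually a better choice than hand-rolled encoding; this version only shows how the pieces fit together.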

## Session Creation Model

**Important**: Video SDK sessions are created **just-in-time**, not in advance.

| Aspect | Video SDK | Meeting SDK |
|--------|-----------|-------------|
| Pre-creation | NOT required | Create meeting via API first |
| Session start | First participant joins with topic | Join existing meeting ID |
| Identifier | Topic: any string (you define it) | Meeting ID from API |
| Scheduling | N/A - sessions are ad-hoc | Meetings can be scheduled |

### How Sessions Work

1. **No pre-creation needed**: Sessions don't exist until someone joins
2. **Topic identifies the session**: All participants who join with the same `topic` string end up in the same session
3. **First join creates it**: The session is created when the first participant joins
4. **No meeting ID**: There's no numeric meeting ID like in Zoom Meetings

```javascript
// Session is created on-the-fly when first user joins
// Any string can be the topic - it becomes the session identifier
await client.join('my-custom-session-123', signature, 'User Name');

// Other participants (each on their own client) join the SAME session by using the SAME topic
await client.join('my-custom-session-123', signature, 'Another User');
```
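
Since the topic alone decides who ends up together, it helps to derive it in one place so every participant gets an identical string. A minimal Node.js sketch, assuming your app has its own room IDs; `topicForRoom`, the `room-` prefix, and the hashing step are illustrative choices, not SDK requirements.

```javascript
const { createHash } = require('crypto');

// Hypothetical helper: maps an app-level room ID to a stable topic string.
function topicForRoom(roomId) {
  // Normalize so "Team-A" and " team-a " resolve to the same session.
  const normalized = String(roomId).trim().toLowerCase();
  // Hashing yields a fixed-length, hex-only suffix regardless of the input.
  const digest = createHash('sha256').update(normalized).digest('hex');
  return `room-${digest.slice(0, 32)}`;
}
```

Computing the topic on the backend and returning it alongside the signature keeps the two values in sync.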

### Signature Endpoint Setup

The signature endpoint must be accessible from your frontend without CORS issues.

**Option 1: Same-Origin Proxy (Recommended)**

```nginx
# Nginx config
location /api/ {
    proxy_pass http://YOUR_BACKEND_HOST:3005/api/;
    proxy_http_version 1.1;
    proxy_set_header Host $host;
}
```

```javascript
// Frontend uses relative URL (same origin)
const response = await fetch('/api/signature', { ... });
```
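
A fuller version of that request might look like the sketch below. The `fetchSignature` name, the POST method, the `topic` and `role` body fields, and the `{ signature }` response shape are all assumptions; match them to your own backend contract.

```javascript
// Hypothetical helper; fetchImpl is injectable so it can be tested without a network.
async function fetchSignature(topic, role, fetchImpl = fetch) {
  const response = await fetchImpl('/api/signature', {
    method: 'POST',
    headers: { 'Content-Type': 'application/json' },
    body: JSON.stringify({ topic, role }), // assumed request fields
  });
  // fetch() does not reject on HTTP error statuses, so check explicitly.
  if (!response.ok) {
    throw new Error(`Signature request failed: HTTP ${response.status}`);
  }
  const { signature } = await response.json(); // assumed response shape
  if (!signature) {
    throw new Error('Signature missing from response');
  }
  return signature;
}
```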

**Option 2: CORS Configuration**

```javascript
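// Express.js backend
const express = require('express');
const cors = require('cors');

const app = express();
// Allow only your frontend's origin to call the signature endpoint
app.use(cors({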
  origin: ['https://your-domain.com'],
  credentials: true
}));
```

**WARNING:** Mixed content (HTTPS page → HTTP API) will be blocked by browsers.
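
A startup check can catch this misconfiguration before the first join attempt. This is a rough sketch using the standard `URL` API; `isMixedContent` is a hypothetical name, and it ignores browser-specific exemptions such as loopback addresses.

```javascript
// Hypothetical check: true when an HTTPS page would call a plain HTTP endpoint.
function isMixedContent(pageUrl, apiUrl) {
  const page = new URL(pageUrl);
  const api = new URL(apiUrl, page); // relative URLs inherit the page's scheme
  return page.protocol === 'https:' && api.protocol === 'http:';
}

console.log(isMixedContent('https://your-domain.com/', '/api/signature')); // false
console.log(isMixedContent('https://your-domain.com/', 'http://your-domain.com:3005/api/')); // true
```

Relative URLs always pass this check, which is one more reason the same-origin proxy is the recommended option.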

## Use Cases

| Use Case | Description |
|----------|-------------|
| [Video SDK BYOS (Bring Your Own Storage)](../general/use-cases/video-sdk-bring-your-own-storage.md) | Save recordings directly to your S3 bucket |

## BYOS (Bring Your Own Storage)

BYOS is a Video SDK feature: Zoom saves cloud recordings **directly** to your Amazon S3 bucket, so no download step is required.

> **Official docs:** https://developers.zoom.us/docs/build/storage/

**Prerequisites:**
- Video SDK account with Cloud Recording add-on (Universal Credit includes this)
- AWS S3 bucket

**Authentication options:**
1. **AWS Access Key** - simpler setup
2. **Cross Account Access** - more secure (IAM role assumption)

**S3 path structure:**
```
Buckets/{bucketName}/cmr/byos/{YYYY}/{MM}/{DD}/{GUID}/cmr_byos/
```
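
That layout can be used to list or index recordings by day. A minimal sketch that follows the path structure above. Both function names are hypothetical.

```javascript
// Hypothetical helper: path prefix covering all recordings for one day.
function byosDayPrefix(bucketName, yyyy, mm, dd) {
  return `Buckets/${bucketName}/cmr/byos/${yyyy}/${mm}/${dd}/`;
}

// Hypothetical helper: splits a path into parts, or returns null if it does not match.
function parseByosPath(path) {
  const match = /^Buckets\/([^/]+)\/cmr\/byos\/(\d{4})\/(\d{2})\/(\d{2})\/([^/]+)\/cmr_byos\/(.+)$/.exec(path);
  if (!match) return null;
  const [, bucketName, year, month, day, guid, file] = match;
  return { bucketName, date: `${year}-${month}-${day}`, guid, file };
}

console.log(byosDayPrefix('my-bucket', '2025', '01', '05')); // Buckets/my-bucket/cmr/byos/2025/01/05/
```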

**Key benefits:**
- Zero download bandwidth costs
- Direct storage during recording
- Config-only setup (no webhook/download code needed)

**Setup location:** Developer Portal → Account Settings → General → Communications Content Storage Location

See **[../general/use-cases/video-sdk-bring-your-own-storage.md](../general/use-cases/video-sdk-bring-your-own-storage.md)** for the complete setup guide.

## Detailed References

### UI & Components
- **[references/ui-toolkit.md](references/ui-toolkit.md)** - Pre-built UI components (Web)
- **[references/triage-intake.md](references/triage-intake.md)** - What to ask first (turn vague reports into answers)
- **[references/session-lifecycle.md](references/session-lifecycle.md)** - Correct API ordering + event-driven rendering
- **[references/licensing-and-entitlements.md](references/licensing-and-entitlements.md)** - License/admin prerequisites
- **[references/token-contract-test-spec.md](references/token-contract-test-spec.md)** - Shared backend token contract and cross-platform smoke test

### Platform Guides
- **[references/authorization.md](references/authorization.md)** - Video SDK JWT generation
- **[web/SKILL.md](web/SKILL.md)** - Web Video SDK (JavaScript/TypeScript) and complete documentation navigation
  - **[web/examples/react-hooks.md](web/examples/react-hooks.md)** - Official React hooks library
  - **[web/examples/framework-integrations.md](web/examples/framework-integrations.md)** - Next.js, Vue/Nuxt patterns
- **[react-native/SKILL.md](react-native/SKILL.md)** - React Native Video SDK (mobile wrapper, helper/event architecture) and documentation navigation
  - **[react-native/examples/session-join-pattern.md](react-native/examples/session-join-pattern.md)** - Tokenized session join flow
- **[flutter/SKILL.md](flutter/SKILL.md)** - Flutter Video SDK (mobile wrapper, event-driven architecture) and documentation navigation
  - **[flutter/examples/session-join-pattern.md](flutter/examples/session-join-pattern.md)** - Tokenized session join flow
- **[android/SKILL.md](android/SKILL.md)** - Android Video SDK (native mobile custom UI, tokenized sessions)
- **[ios/SKILL.md](ios/SKILL.md)** - iOS Video SDK (native mobile custom UI, delegate-driven lifecycle)
- **[macos/SKILL.md](macos/SKILL.md)** - macOS Video SDK (desktop native apps, custom session windows)
- **[unity/SKILL.md](unity/SKILL.md)** - Unity Video SDK wrapper (game-engine integration, scene-driven UX)
- **[linux/SKILL.md](linux/SKILL.md)** - Linux Video SDK overview (C++ headless bots)
- **[linux/linux.md](linux/linux.md)** - Linux C++ SDK (headless bots, raw media capture/injection)
- **[linux/references/linux-reference.md](linux/references/linux-reference.md)** - Linux API Reference
- **[windows/SKILL.md](windows/SKILL.md)** - Windows C++ SDK (desktop applications, raw media capture/injection)
- **[windows/references/windows-reference.md](windows/references/windows-reference.md)** - Windows API Reference
- **[references/troubleshooting.md](references/troubleshooting.md)** - Common issues and solutions
- **[references/forum-top-questions.md](references/forum-top-questions.md)** - Common forum question patterns (what to cover)

## Sample Repositories

### Official (by Zoom)

| Type | Repository | Stars |
|------|------------|-------|
| Web | [videosdk-web-sample](https://github.com/zoom/videosdk-web-sample) | 137 |
| Web NPM | [videosdk-web](https://github.com/zoom/videosdk-web) | 56 |
| Auth | [videosdk-auth-endpoint-sample](https://github.com/zoom/videosdk-auth-endpoint-sample) | 23 |
| UI Toolkit Web | [videosdk-zoom-ui-toolkit-web](https://github.com/zoom/videosdk-zoom-ui-toolkit-web) | 17 |
| UI Toolkit React | [videosdk-zoom-ui-toolkit-react-sample](https://github.com/zoom/videosdk-zoom-ui-toolkit-react-sample) | 17 |
| Next.js | [videosdk-nextjs-quickstart](https://github.com/zoom/videosdk-nextjs-quickstart) | 16 |
| Telehealth | [VideoSDK-Web-Telehealth](https://github.com/zoom/VideoSDK-Web-Telehealth) | 11 |
| Linux | [videosdk-linux-raw-recording-sample](https://github.com/zoom/videosdk-linux-raw-recording-sample) | - |

**Full list**: See [general/references/community-repos.md](../general/references/community-repos.md)

## Resources

- **Official docs**: https://developers.zoom.us/docs/video-sdk/
- **Developer forum**: https://devforum.zoom.us/

## Environment Variables

- See [references/environment-variables.md](references/environment-variables.md) for standardized `.env` keys and where to find each value.

## Linux Operations

- [linux/RUNBOOK.md](linux/RUNBOOK.md) - Linux platform preflight and debugging checklist.
