# Video SDK Android 5-Minute Preflight Runbook

Run these checks before deep debugging.

## Skill Doc Standard Note

- Skill entrypoint is `SKILL.md`.
- This runbook is an operational convention (recommended), not a required skill file.
- SDK/API names can change between versions; validate current names against the official docs or the raw docs (see Source Checkpoints) before release.

## 1) Confirm Integration Surface

- Confirm this is a Video SDK custom session flow for Android (not Meeting SDK).
- Verify that UI and app state are driven by Video SDK session events, not Meeting SDK meeting semantics.
- If the app uses a wrapper platform, also check that state stays synchronized across the JS/native bridge.
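
One quick way to confirm the surface is to check which SDK entry-point class the build actually contains. A minimal sketch, assuming the entry points are named `us.zoom.sdk.ZoomVideoSDK` (Video SDK) and `us.zoom.sdk.ZoomSDK` (Meeting SDK); verify both names against your SDK version. `SdkSurfaceCheck` is a hypothetical helper.

```java
import java.util.function.Predicate;

// Hypothetical helper, not part of any Zoom SDK.
final class SdkSurfaceCheck {
    // Assumed entry-point class names; verify against the SDK version in use.
    static final String VIDEO_SDK = "us.zoom.sdk.ZoomVideoSDK";
    static final String MEETING_SDK = "us.zoom.sdk.ZoomSDK";

    enum Surface { VIDEO, MEETING, BOTH, NONE }

    // The lookup is injected so the logic can be tested without either SDK.
    static Surface classify(Predicate<String> isPresent) {
        boolean video = isPresent.test(VIDEO_SDK);
        boolean meeting = isPresent.test(MEETING_SDK);
        if (video && meeting) return Surface.BOTH;
        if (video) return Surface.VIDEO;
        if (meeting) return Surface.MEETING;
        return Surface.NONE;
    }

    // Looks the class up without running its static initializers.
    static boolean onClasspath(String className) {
        try {
            Class.forName(className, false, SdkSurfaceCheck.class.getClassLoader());
            return true;
        } catch (ClassNotFoundException e) {
            return false;
        }
    }

    public static void main(String[] args) {
        System.out.println(classify(SdkSurfaceCheck::onClasspath));
    }
}
```

Prefer a debug build for this check, since code shrinking can rename or strip classes and produce a false `NONE`.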

## 2) Confirm Required Credentials

- Video SDK app credentials (SDK Key/Secret) are stored server-side; the secret never ships in the Android app.
- The session JWT is generated by the backend.
- Session fields (`sessionName`, `userName`, role type) are resolved before join.
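
The backend side of this checklist can be sketched as an HS256-signed JWT. The claim names (`app_key`, `tpc`, `role_type`, `version`, `iat`, `exp`), the role values, and the one-hour lifetime are assumptions to validate against current docs; `SessionTokenIssuer` and the placeholder credentials are hypothetical.

```java
import java.nio.charset.StandardCharsets;
import java.security.GeneralSecurityException;
import java.util.Base64;
import javax.crypto.Mac;
import javax.crypto.spec.SecretKeySpec;

// Hypothetical backend helper. Runs on the server, never in the Android app.
final class SessionTokenIssuer {
    private static final Base64.Encoder B64 = Base64.getUrlEncoder().withoutPadding();

    static String issue(String sdkKey, String sdkSecret, String sessionName,
                        int roleType, long nowSec, long ttlSec) {
        // Restrict input so the hand-built JSON needs no escaping.
        if (!sessionName.matches("[A-Za-z0-9 _-]+")) {
            throw new IllegalArgumentException("unsupported sessionName");
        }
        String header = "{\"alg\":\"HS256\",\"typ\":\"JWT\"}";
        // Claim names are assumptions; verify against current docs.
        String payload = "{\"app_key\":\"" + sdkKey + "\""
                + ",\"tpc\":\"" + sessionName + "\""
                + ",\"role_type\":" + roleType
                + ",\"version\":1"
                + ",\"iat\":" + nowSec
                + ",\"exp\":" + (nowSec + ttlSec) + "}";
        String signingInput = encode(header) + "." + encode(payload);
        try {
            Mac mac = Mac.getInstance("HmacSHA256");
            mac.init(new SecretKeySpec(sdkSecret.getBytes(StandardCharsets.UTF_8), "HmacSHA256"));
            byte[] signature = mac.doFinal(signingInput.getBytes(StandardCharsets.UTF_8));
            return signingInput + "." + B64.encodeToString(signature);
        } catch (GeneralSecurityException e) {
            throw new IllegalStateException("signing failed", e);
        }
    }

    private static String encode(String json) {
        return B64.encodeToString(json.getBytes(StandardCharsets.UTF_8));
    }

    public static void main(String[] args) {
        long now = System.currentTimeMillis() / 1000;
        // Placeholder credentials; role 1 is assumed to mean host, 0 participant.
        System.out.println(issue("demo-key", "demo-secret", "demo-session", 1, now, 3600));
    }
}
```

In production, a maintained JWT library is a safer choice than hand-built JSON.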

## 3) Confirm Lifecycle Order

1. Initialize the SDK client/context and register event listeners.
2. Fetch the session token from the backend.
3. Join the session, then establish media streams.
4. Handle participant/media/control events while the session is active.
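
The ordering above can be enforced with a small phase guard that fails loudly on out-of-order calls. A minimal sketch, assuming join completes through a callback; `VideoClient`, its methods, and `FakeClient` are hypothetical stand-ins, not SDK API names.

```java
import java.util.ArrayList;
import java.util.List;
import java.util.function.Supplier;

final class SessionLifecycle {
    // Hypothetical facade over the real SDK calls.
    interface VideoClient {
        void initialize();
        void addListener(SessionLifecycle listener);
        void join(String sessionName, String userName, String token);
        void startMedia();
    }

    enum Phase { NEW, INITIALIZED, TOKEN_READY, JOINING, ACTIVE }

    private final VideoClient client;
    private Phase phase = Phase.NEW;
    private String token;

    SessionLifecycle(VideoClient client) { this.client = client; }

    Phase phase() { return phase; }

    void initialize() {
        require(Phase.NEW);
        client.initialize();
        client.addListener(this); // Listen before joining so no event is missed.
        phase = Phase.INITIALIZED;
    }

    void fetchToken(Supplier<String> backend) {
        require(Phase.INITIALIZED);
        token = backend.get();
        phase = Phase.TOKEN_READY;
    }

    void join(String sessionName, String userName) {
        require(Phase.TOKEN_READY);
        phase = Phase.JOINING; // Set first in case the callback fires immediately.
        client.join(sessionName, userName, token);
    }

    // Called from the (assumed) join-success callback; media starts only here.
    void onJoined() {
        require(Phase.JOINING);
        phase = Phase.ACTIVE;
        client.startMedia();
    }

    private void require(Phase expected) {
        if (phase != expected) {
            throw new IllegalStateException("expected " + expected + " but was " + phase);
        }
    }

    // Hypothetical test double that records calls and joins synchronously.
    static final class FakeClient implements VideoClient {
        final List<String> calls = new ArrayList<>();
        private SessionLifecycle listener;
        public void initialize() { calls.add("initialize"); }
        public void addListener(SessionLifecycle l) { listener = l; calls.add("addListener"); }
        public void join(String s, String u, String t) { calls.add("join"); listener.onJoined(); }
        public void startMedia() { calls.add("startMedia"); }
    }

    public static void main(String[] args) {
        FakeClient fake = new FakeClient();
        SessionLifecycle lifecycle = new SessionLifecycle(fake);
        lifecycle.initialize();
        lifecycle.fetchToken(() -> "fake-token");
        lifecycle.join("demo-session", "demo-user");
        System.out.println(fake.calls); // [initialize, addListener, join, startMedia]
    }
}
```

On Android, the real token request must run off the main thread; the guard itself is not thread-safe, so drive it from one thread.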

## 4) Confirm Event/State Handling

- Keep participant state keyed by user/session IDs.
- Reconcile subscribe/unsubscribe transitions for video/audio/share streams so local state matches what is actually subscribed.
- Handle reconnect and device-change events as explicit state transitions rather than ignoring them.
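
One way to cover all three points is to track desired and confirmed subscriptions separately and act on the difference. A minimal sketch with hypothetical names throughout; it clears its own confirmed state on a reconnect and its confirmed audio state on an audio device change.

```java
import java.util.Collections;
import java.util.EnumSet;
import java.util.HashMap;
import java.util.Map;
import java.util.Set;

// Hypothetical state holder; handler names are not SDK callback names.
final class ParticipantStore {
    enum Media { VIDEO, AUDIO, SHARE }

    private final Map<String, Set<Media>> desired = new HashMap<>(); // What the UI wants.
    private final Map<String, Set<Media>> active = new HashMap<>();  // What callbacks confirmed.

    static String key(String sessionId, String userId) { return sessionId + ":" + userId; }

    void want(String key, Media media, boolean on) {
        if (on) entry(desired, key).add(media); else entry(desired, key).remove(media);
    }

    void onSubscribed(String key, Media media) { entry(active, key).add(media); }

    void onUnsubscribed(String key, Media media) { entry(active, key).remove(media); }

    void onUserLeft(String key) { desired.remove(key); active.remove(key); }

    // State transition: drop all confirmed state so it is reconciled again.
    void onReconnect() { active.clear(); }

    // State transition: drop confirmed audio state so it is reconciled again.
    void onAudioDeviceChanged() { active.values().forEach(s -> s.remove(Media.AUDIO)); }

    Set<Media> toSubscribe(String key) { return difference(desired, active, key); }

    Set<Media> toUnsubscribe(String key) { return difference(active, desired, key); }

    private static Set<Media> entry(Map<String, Set<Media>> map, String key) {
        return map.computeIfAbsent(key, k -> EnumSet.noneOf(Media.class));
    }

    // Returns a[key] minus b[key] as a new set.
    private static Set<Media> difference(Map<String, Set<Media>> a,
                                         Map<String, Set<Media>> b, String key) {
        Set<Media> result = EnumSet.noneOf(Media.class);
        result.addAll(a.getOrDefault(key, Collections.emptySet()));
        result.removeAll(b.getOrDefault(key, Collections.emptySet()));
        return result;
    }

    public static void main(String[] args) {
        ParticipantStore store = new ParticipantStore();
        String user = key("session-1", "user-1");
        store.want(user, Media.VIDEO, true);
        store.want(user, Media.AUDIO, true);
        store.onSubscribed(user, Media.VIDEO);
        System.out.println(store.toSubscribe(user)); // [AUDIO]
        store.onReconnect();
        System.out.println(store.toSubscribe(user)); // [VIDEO, AUDIO]
    }
}
```

Recomputing the difference after every event keeps duplicate callbacks harmless, because set updates are idempotent.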

## 5) Confirm Cleanup + Upgrade Posture

- Leave (or end) the session and release helper/client resources.
- Remove listeners to avoid duplicate callbacks on rejoin.
- Re-check SDK version compatibility before shipping an update.
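
Cleanup is easier to get right when each setup step registers its own undo action. A minimal sketch of a last-in, first-out cleanup stack; `SessionScope` is hypothetical, and the printed steps stand in for real SDK calls.

```java
import java.util.ArrayDeque;
import java.util.Deque;

// Hypothetical helper: one instance per joined session.
final class SessionScope implements AutoCloseable {
    private final Deque<Runnable> cleanups = new ArrayDeque<>();

    void onClose(Runnable cleanup) { cleanups.push(cleanup); }

    // Runs cleanups in reverse order. Each runs at most once, so a second close is a no-op.
    @Override
    public void close() {
        RuntimeException first = null;
        while (!cleanups.isEmpty()) {
            try {
                cleanups.pop().run();
            } catch (RuntimeException e) {
                // Keep going so one failure does not leak the remaining resources.
                if (first == null) first = e; else first.addSuppressed(e);
            }
        }
        if (first != null) throw first;
    }

    public static void main(String[] args) {
        SessionScope scope = new SessionScope();
        scope.onClose(() -> System.out.println("remove listener")); // After adding the listener.
        scope.onClose(() -> System.out.println("leave session"));   // After joining.
        scope.onClose(() -> System.out.println("release helpers")); // After starting media.
        scope.close(); // Prints: release helpers, leave session, remove listener (one per line).
    }
}
```

If the app relies on a leave-complete callback, defer listener removal until that callback fires.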

## 6) Quick Probes

- Token issuance and join succeed end-to-end at least once.
- Audio/video publish and subscribe operations complete and fire the expected callbacks.
- Leave/rejoin works without leaking listeners or stream state.
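
The leave/rejoin probe can be automated by counting callbacks per event across several cycles: a leaked listener shows up as more than one delivery. A minimal sketch, assuming synchronous delivery; `Session` and `FakeSession` are hypothetical wrappers, not SDK types.

```java
import java.util.ArrayList;
import java.util.List;
import java.util.concurrent.atomic.AtomicInteger;

final class RejoinProbe {
    // Hypothetical wrapper around the app's own join/leave code.
    interface Session {
        void join(Runnable listener);
        void triggerEvent();
        void leave();
    }

    // True only if every cycle delivers exactly one callback for one event.
    static boolean deliversOncePerEvent(Session session, int cycles) {
        AtomicInteger hits = new AtomicInteger();
        for (int i = 0; i < cycles; i++) {
            hits.set(0);
            session.join(hits::incrementAndGet);
            session.triggerEvent();
            session.leave();
            if (hits.get() != 1) return false;
        }
        return true;
    }

    // Hypothetical test double that can simulate a listener leak.
    static final class FakeSession implements Session {
        private final List<Runnable> listeners = new ArrayList<>();
        private final boolean removeOnLeave;
        FakeSession(boolean removeOnLeave) { this.removeOnLeave = removeOnLeave; }
        public void join(Runnable listener) { listeners.add(listener); }
        public void triggerEvent() { listeners.forEach(Runnable::run); }
        public void leave() { if (removeOnLeave) listeners.clear(); }
    }

    public static void main(String[] args) {
        System.out.println(deliversOncePerEvent(new FakeSession(true), 3));  // true
        System.out.println(deliversOncePerEvent(new FakeSession(false), 3)); // false
    }
}
```

At least two cycles are needed, since a leak only surfaces on rejoin. Against a real session, wait for each callback before counting.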

## 7) Fast Decision Tree

- Join fails immediately -> invalid/expired token, or join fields that do not match the token.
- Media state stuck -> listener bound late or in the wrong order, or a permission/device problem.
- Inconsistent behavior after an update -> wrapper/native SDK version mismatch.
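
For the "join fails immediately" branch, decoding the token payload can separate expiry from a field mismatch. A minimal sketch, assuming the session name is carried in a `tpc` claim and compared exactly; `TokenTriage` is hypothetical and does not verify the signature.

```java
import java.nio.charset.StandardCharsets;
import java.util.Base64;
import java.util.regex.Matcher;
import java.util.regex.Pattern;

// Hypothetical debugging helper; reads claims only, no signature check.
final class TokenTriage {
    enum Result { MALFORMED, MISSING_CLAIM, EXPIRED, SESSION_MISMATCH, LOOKS_OK }

    private static final Pattern EXP = Pattern.compile("\"exp\"\\s*:\\s*(\\d+)");
    // Assumed claim name for the session name; verify against current docs.
    private static final Pattern TPC = Pattern.compile("\"tpc\"\\s*:\\s*\"([^\"]*)\"");

    static Result diagnose(String jwt, String sessionName, long nowSec) {
        String[] parts = jwt.split("\\.");
        if (parts.length != 3) return Result.MALFORMED;
        String payload;
        try {
            payload = new String(Base64.getUrlDecoder().decode(parts[1]), StandardCharsets.UTF_8);
        } catch (IllegalArgumentException e) {
            return Result.MALFORMED; // Payload is not valid base64url.
        }
        Matcher exp = EXP.matcher(payload);
        Matcher tpc = TPC.matcher(payload);
        if (!exp.find() || !tpc.find()) return Result.MISSING_CLAIM;
        if (Long.parseLong(exp.group(1)) <= nowSec) return Result.EXPIRED;
        if (!tpc.group(1).equals(sessionName)) return Result.SESSION_MISMATCH;
        return Result.LOOKS_OK;
    }

    // Builds a fake token with dummy header and signature segments.
    static String fakeToken(String payloadJson) {
        String body = Base64.getUrlEncoder().withoutPadding()
                .encodeToString(payloadJson.getBytes(StandardCharsets.UTF_8));
        return "header." + body + ".signature";
    }

    public static void main(String[] args) {
        String token = fakeToken("{\"tpc\":\"room-a\",\"exp\":2000}");
        System.out.println(diagnose(token, "room-a", 3000)); // EXPIRED
        System.out.println(diagnose(token, "room-b", 1000)); // SESSION_MISMATCH
    }
}
```

If the result is `LOOKS_OK` and join still fails, check the signing secret and SDK Key on the backend next.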

## 8) Source Checkpoints

### Official docs

- https://developers.zoom.us/docs/video-sdk/android/
- https://marketplacefront.zoom.us/sdk/custom/android/index.html

### Raw docs in repo

- `tools/zoom-crawler/raw-docs/developers.zoom.us/docs/video-sdk/android/`
- `tools/zoom-crawler/raw-docs/marketplacefront.zoom.us/sdk/video-sdk/android/`
