---
name: zoom-video-sdk-android
description: |
  Zoom Video SDK for Android native apps. Use when building custom Android video experiences
  with full UI control, session tokens, raw media options, and event-driven participant state.
user-invocable: false
triggers:
  - "video sdk android"
  - "zoom video android"
  - "android custom video"
  - "android video session"
---

# Zoom Video SDK (Android)

Use this skill when building native Android apps that run custom real-time video sessions on the Zoom Video SDK.

## Start Here

1. [android.md](android.md)
2. [concepts/lifecycle-workflow.md](concepts/lifecycle-workflow.md)
3. [concepts/architecture.md](concepts/architecture.md)
4. [examples/session-join-pattern.md](examples/session-join-pattern.md)
5. [scenarios/high-level-scenarios.md](scenarios/high-level-scenarios.md)
6. [references/android-reference-map.md](references/android-reference-map.md)
7. [references/environment-variables.md](references/environment-variables.md)
8. [references/versioning-and-compatibility.md](references/versioning-and-compatibility.md)
9. [troubleshooting/common-issues.md](troubleshooting/common-issues.md)

## Key Sources

- Docs: https://developers.zoom.us/docs/video-sdk/android/
- API reference: https://marketplacefront.zoom.us/sdk/custom/android/index.html
- Parent Video SDK guide: [../SKILL.md](../SKILL.md)

## Operations

- [RUNBOOK.md](RUNBOOK.md) - 5-minute preflight and debugging checklist.
