# Android Video SDK Overview

## What this platform skill is for

- Building a fully custom Android video session UI (not the Zoom Meeting UI)
- Managing join/leave and participant state via Video SDK events
- Handling camera, microphone, screen share, chat, command channel, and optional raw data paths

## Primary implementation path

1. The backend generates a short-lived Video SDK token using the Video SDK Key/Secret.
2. The Android app initializes the SDK and joins a session with `sessionName` and the token.
3. The app binds SDK events (user join/leave, video/audio/share changes) to UI state.
4. The app starts and stops media explicitly and cleans up SDK resources on leave.
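
The client-side steps above (join, event binding, explicit media control, cleanup) can be sketched as a small controller. This is a minimal sketch, not the Video SDK API: `SessionClient`, `SessionController`, and all of their method names are hypothetical stand-ins for an adapter you would write around the real SDK calls and listener callbacks.

```java
import java.util.Collections;
import java.util.LinkedHashMap;
import java.util.Map;

// Hypothetical adapter around the real SDK; these are NOT Video SDK method names.
interface SessionClient {
    void join(String sessionName, String token);
    void startMedia();
    void stopMedia();
    void leave();
    void release();
}

// Hypothetical controller that turns SDK events into state the UI can render.
final class SessionController {
    private final SessionClient client;
    private final Map<String, Boolean> videoOnByUser = new LinkedHashMap<>();
    private boolean joined;
    private boolean mediaStarted;

    SessionController(SessionClient client) {
        this.client = client;
    }

    // The token comes from the backend; the app only passes it along.
    void join(String sessionName, String token) {
        client.join(sessionName, token);
    }

    // Event handlers: forward the adapter's listener callbacks to these methods.
    void onSessionJoined() {
        joined = true;
    }

    void onUserJoined(String userId) {
        videoOnByUser.putIfAbsent(userId, false);
    }

    void onUserLeft(String userId) {
        videoOnByUser.remove(userId);
    }

    void onVideoChanged(String userId, boolean on) {
        videoOnByUser.replace(userId, on); // no effect for users not in the roster
    }

    // Media starts only on an explicit call, and only after the join event.
    void startMedia() {
        if (joined && !mediaStarted) {
            client.startMedia();
            mediaStarted = true;
        }
    }

    // Stop media before asking to leave.
    void leave() {
        if (mediaStarted) {
            client.stopMedia();
            mediaStarted = false;
        }
        client.leave();
    }

    // Clean up SDK resources on leave.
    void onSessionLeft() {
        joined = false;
        mediaStarted = false;
        videoOnByUser.clear();
        client.release();
    }

    // Read-only view of userId -> video on/off for the UI layer.
    Map<String, Boolean> roster() {
        return Collections.unmodifiableMap(videoOnByUser);
    }
}
```

Keeping SDK calls behind an interface lets the state logic run in plain unit tests. The class is not thread-safe, so call it from one thread, such as the main thread.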

## Prerequisites

- Android Studio with supported Gradle and Android Gradle Plugin (AGP) versions
- Video SDK Android package (`mobilertc.aar`)
- Backend endpoint that generates the Video SDK JWT
- Runtime request and result handling for camera and microphone permissions
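
The runtime permission check can be isolated in a small helper that reports which permissions still need to be requested. This is a minimal sketch: `PermissionGate` and `missing` are hypothetical names, and it covers the camera and microphone permissions listed above, so check the Video SDK docs for any additional permissions your features need.

```java
import java.util.Arrays;
import java.util.List;
import java.util.function.Predicate;

// Hypothetical helper; not part of the Video SDK or the Android framework.
final class PermissionGate {
    // Values of Manifest.permission.CAMERA and Manifest.permission.RECORD_AUDIO.
    private static final List<String> REQUIRED = Arrays.asList(
            "android.permission.CAMERA",
            "android.permission.RECORD_AUDIO");

    private PermissionGate() {}

    // Returns the required permissions that are not yet granted, in list order.
    static String[] missing(Predicate<String> isGranted) {
        return REQUIRED.stream()
                .filter(isGranted.negate())
                .toArray(String[]::new);
    }
}
```

On a device, the predicate could be `p -> ContextCompat.checkSelfPermission(context, p) == PackageManager.PERMISSION_GRANTED`. Request whatever the helper returns before starting media, and declare the same permissions in `AndroidManifest.xml`.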

## Important notes

- Video SDK session authentication uses a token (JWT) generated on the server.
- Do not use Meeting SDK payload fields (`meetingNumber`, `passWord`) in Video SDK flows.
- Keep token generation and key/secret handling server-side only.
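
To show what server-side token generation involves, here is a minimal sketch that signs a JWT with the JDK alone. The HS256 algorithm and the claim names (`app_key`, `role_type`, `tpc`, `version`, `iat`, `exp`) are assumptions to verify against the Video SDK authorization docs, and `VideoSdkTokenSigner` and its parameters are hypothetical names.

```java
import java.nio.charset.StandardCharsets;
import java.security.GeneralSecurityException;
import java.util.Base64;
import javax.crypto.Mac;
import javax.crypto.spec.SecretKeySpec;

// Hypothetical backend-only helper; never ship this class or the secret in the app.
final class VideoSdkTokenSigner {
    private static final Base64.Encoder B64URL = Base64.getUrlEncoder().withoutPadding();

    private VideoSdkTokenSigner() {}

    // issuedAt is Unix time in seconds; ttlSeconds keeps the token short-lived.
    static String sign(String sdkKey, String sdkSecret, String sessionName,
                       int roleType, long issuedAt, long ttlSeconds) {
        // Assumption: HS256 and these claim names match what the Video SDK expects.
        String header = "{\"alg\":\"HS256\",\"typ\":\"JWT\"}";
        String payload = "{\"app_key\":\"" + jsonSafe(sdkKey) + "\""
                + ",\"role_type\":" + roleType
                + ",\"tpc\":\"" + jsonSafe(sessionName) + "\""
                + ",\"version\":1"
                + ",\"iat\":" + issuedAt
                + ",\"exp\":" + (issuedAt + ttlSeconds) + "}";
        String signingInput = encode(header) + "." + encode(payload);
        try {
            Mac mac = Mac.getInstance("HmacSHA256");
            mac.init(new SecretKeySpec(sdkSecret.getBytes(StandardCharsets.UTF_8), "HmacSHA256"));
            byte[] signature = mac.doFinal(signingInput.getBytes(StandardCharsets.US_ASCII));
            return signingInput + "." + B64URL.encodeToString(signature);
        } catch (GeneralSecurityException e) {
            throw new IllegalStateException("could not sign token", e);
        }
    }

    private static String encode(String json) {
        return B64URL.encodeToString(json.getBytes(StandardCharsets.UTF_8));
    }

    // The JSON is built by hand, so reject characters that would need escaping.
    private static String jsonSafe(String value) {
        if (value.chars().anyMatch(c -> c < 0x20 || c == '"' || c == '\\')) {
            throw new IllegalArgumentException("value contains characters that need JSON escaping");
        }
        return value;
    }
}
```

The endpoint returns only the signed token, so the secret never reaches the device. A production backend would normally use a maintained JWT library and authenticate the caller before choosing the session name and role.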

## Source links

- Docs: https://developers.zoom.us/docs/video-sdk/android/
- API reference: https://marketplacefront.zoom.us/sdk/custom/android/index.html
