# Android Architecture Concept

```mermaid
flowchart LR
  UI[Android UI Layer] --> VM[Session ViewModel / Controller]
  VM --> SDK[Zoom Video SDK Android]
  VM --> API[Token API]
  API --> Signer[Server-side JWT Signer]
  Signer --> Market[Video SDK App Credentials]
  SDK --> Events[Participant/Media Events]
  Events --> UI
```
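
The controller's two outbound edges in the diagram (to the Token API and to the SDK) can be sketched as injected interfaces. This is a minimal sketch: `TokenApi`, `VideoSdkGateway`, `JoinController`, and their method signatures are hypothetical names used for illustration, not Zoom Video SDK types.

```java
import java.util.Objects;

/** Hypothetical client for the backend Token API. JWT signing happens on the server. */
interface TokenApi {
    /** Returns a signed session token, or null if the backend refused the request. */
    String fetchToken(String sessionName, String userName);
}

/** Hypothetical wrapper; a real implementation would delegate to the Zoom Video SDK. */
interface VideoSdkGateway {
    void join(String sessionName, String userName, String token);
}

/** Hypothetical controller: the only class that talks to both the Token API and the SDK. */
final class JoinController {
    private final TokenApi tokenApi;
    private final VideoSdkGateway sdk;

    JoinController(TokenApi tokenApi, VideoSdkGateway sdk) {
        this.tokenApi = Objects.requireNonNull(tokenApi);
        this.sdk = Objects.requireNonNull(sdk);
    }

    /** Fetches a token, then joins. Returns false without calling the SDK if no token came back. */
    boolean join(String sessionName, String userName) {
        String token = tokenApi.fetchToken(sessionName, userName);
        if (token == null || token.isEmpty()) {
            return false;
        }
        sdk.join(sessionName, userName, token);
        return true;
    }
}
```

With this shape the UI never handles tokens, and both dependencies can be replaced with fakes in unit tests. The token fetch is synchronous here for brevity; on Android, a real network call has to run off the main thread.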

## Design guidance

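- Create and sign tokens only on the backend; the app requests a token from the Token API and never embeds the Video SDK app credentials.
- Keep SDK calls behind the session controller or ViewModel boundary so the UI layer never calls the SDK directly.
- Drive the UI from SDK participant and media events, so the displayed participant state does not go stale.
- Model join, start-media, and leave as explicit state transitions, and reject actions that are invalid in the current state.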
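
The event-driven UI and explicit-transition guidelines could be combined as in the sketch below. The state names, the allowed transitions, `SessionModel`, and its `onParticipant*` methods are all assumptions for illustration, not Zoom Video SDK APIs; real SDK callbacks would be forwarded into these methods.

```java
import java.util.Collections;
import java.util.LinkedHashSet;
import java.util.Set;
import java.util.function.BiConsumer;

/** Hypothetical session lifecycle; the transition table is an assumption. */
enum SessionState {
    IDLE, JOINING, JOINED, MEDIA_ACTIVE, LEAVING;

    boolean canMoveTo(SessionState next) {
        switch (this) {
            case IDLE:         return next == JOINING;
            case JOINING:      return next == JOINED || next == IDLE; // IDLE on join failure
            case JOINED:       return next == MEDIA_ACTIVE || next == LEAVING;
            case MEDIA_ACTIVE: return next == JOINED || next == LEAVING; // JOINED when media stops
            case LEAVING:      return next == IDLE;
            default:           return false;
        }
    }
}

/** Hypothetical model owned by the ViewModel; assumes calls arrive on a single thread. */
final class SessionModel {
    private final Set<String> participants = new LinkedHashSet<>();
    private final BiConsumer<SessionState, Set<String>> render;
    private SessionState state = SessionState.IDLE;

    SessionModel(BiConsumer<SessionState, Set<String>> render) {
        this.render = render;
    }

    SessionState state() {
        return state;
    }

    /** Applies a transition, or returns false and changes nothing if it is not allowed. */
    boolean moveTo(SessionState next) {
        if (!state.canMoveTo(next)) {
            return false;
        }
        state = next;
        if (state == SessionState.IDLE) {
            participants.clear(); // Drop the roster so it cannot leak into the next session.
        }
        publish();
        return true;
    }

    /** Hypothetical hook for an SDK "participant joined" event; duplicates are ignored. */
    void onParticipantJoined(String id) {
        if (state != SessionState.IDLE && participants.add(id)) {
            publish();
        }
    }

    /** Hypothetical hook for an SDK "participant left" event; unknown ids are ignored. */
    void onParticipantLeft(String id) {
        if (participants.remove(id)) {
            publish();
        }
    }

    /** Hands the UI a read-only snapshot rather than the mutable set. */
    private void publish() {
        render.accept(state, Collections.unmodifiableSet(new LinkedHashSet<>(participants)));
    }
}
```

Because the UI only receives snapshots, it has no participant list of its own to fall out of date, and an out-of-order action such as starting media before the join completes is rejected in one place.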
