# Android Lifecycle Workflow

```mermaid
flowchart TD
  A[Fetch token from backend] --> B[Initialize Video SDK]
  B --> C[Join session]
  C --> D[Bind event listeners]
  D --> E[Start local media]
  E --> F[Handle remote user/media events]
  F --> G[Leave session]
  G --> H[Clean up listeners and media]
```

## Operational sequence

1. Request a session token from your backend, authenticating with the app's auth context.
2. Initialize the SDK and register the core listeners before joining, so the join callback is not missed.
3. Join the session with the session name/topic, display name, and token.
4. Start the local camera/mic only after the join succeeds.
5. Start or stop rendering remote users when events report a change in their media state.
6. On leave or disconnect, unsubscribe the listeners and release media resources.
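
The six steps above can be sketched as a small controller that enforces their order. This is a minimal sketch, not the Video SDK API: `TokenProvider`, `SessionListener`, `VideoClient`, `SessionController`, `FakeClient`, and all of their methods are hypothetical names, assumed here as a thin wrapper you would map onto the real SDK calls. `FakeClient` only records calls so the sequence can run without a device.

```java
import java.util.ArrayList;
import java.util.LinkedHashSet;
import java.util.List;
import java.util.Set;

// Assumption: every type below is hypothetical, not part of the Video SDK.
interface TokenProvider { String fetchToken(String sessionName); }

interface SessionListener {
    void onJoined();
    void onRemoteVideoChanged(String userId, boolean videoOn);
    void onLeft(); // assumed to fire on both leave and disconnect
}

interface VideoClient {
    void initialize();
    void addListener(SessionListener listener);
    void removeListener(SessionListener listener);
    void join(String sessionName, String displayName, String token);
    void startLocalMedia();
    void stopLocalMedia();
    void setRemoteRendering(String userId, boolean enabled);
    void leave();
}

final class SessionController implements SessionListener {
    private final TokenProvider tokens;
    private final VideoClient client;
    private final Set<String> rendered = new LinkedHashSet<>();
    private boolean active;
    private boolean mediaStarted;

    SessionController(TokenProvider tokens, VideoClient client) {
        this.tokens = tokens;
        this.client = client;
    }

    void start(String sessionName, String displayName) {
        if (active) throw new IllegalStateException("session already started");
        String token = tokens.fetchToken(sessionName); // step 1
        client.initialize();                           // step 2
        client.addListener(this);                      // step 2: before join
        active = true;
        client.join(sessionName, displayName, token);  // step 3
    }

    void leave() { if (active) client.leave(); } // cleanup runs in onLeft()

    @Override public void onJoined() { // step 4: media starts only after join
        if (!active || mediaStarted) return;
        client.startLocalMedia();
        mediaStarted = true;
    }

    @Override public void onRemoteVideoChanged(String userId, boolean videoOn) {
        if (!active) return;
        // Step 5: update rendering only when this user's state actually changed.
        boolean changed = videoOn ? rendered.add(userId) : rendered.remove(userId);
        if (changed) client.setRemoteRendering(userId, videoOn);
    }

    @Override public void onLeft() { // step 6: repeated calls are no-ops
        if (!active) return;
        active = false;
        for (String userId : rendered) client.setRemoteRendering(userId, false);
        rendered.clear();
        if (mediaStarted) client.stopLocalMedia();
        mediaStarted = false;
        client.removeListener(this);
    }
}

// Records calls and fires callbacks synchronously, for demonstration only.
final class FakeClient implements VideoClient {
    final List<String> calls = new ArrayList<>();
    private SessionListener listener;

    public void initialize() { calls.add("initialize"); }
    public void addListener(SessionListener l) { listener = l; calls.add("addListener"); }
    public void removeListener(SessionListener l) { listener = null; calls.add("removeListener"); }
    public void join(String s, String d, String t) { calls.add("join"); if (listener != null) listener.onJoined(); }
    public void startLocalMedia() { calls.add("startLocalMedia"); }
    public void stopLocalMedia() { calls.add("stopLocalMedia"); }
    public void setRemoteRendering(String id, boolean on) { calls.add("render " + id + " " + on); }
    public void leave() { calls.add("leave"); if (listener != null) listener.onLeft(); }
}

final class LifecycleDemo {
    public static void main(String[] args) {
        FakeClient client = new FakeClient();
        SessionController controller = new SessionController(name -> "demo-token", client);
        controller.start("demo-session", "Demo User");
        controller.onRemoteVideoChanged("alice", true); // simulate a remote event
        controller.leave();
        System.out.println(client.calls);
    }
}
```

Cleanup lives in `onLeft()` rather than `leave()`, so a user-initiated leave and an unexpected disconnect share one teardown path. In a real app, the token request must run off the main thread because Android disallows network calls there, and the controller's state assumes all callbacks arrive on a single thread.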
