# Android Session Join Pattern

```kotlin
suspend fun joinVideoSession(sessionName: String, userName: String) {
  val token = tokenApi.getVideoSdkToken(sessionName, userName)

  val initResult = videoSdk.initialize(initParams)
  check(initResult.isSuccess) { "SDK init failed" }

  videoSdk.addListener(sessionListener)

  val joinResult = videoSdk.joinSession(
    sessionName = sessionName,
    userName = userName,
    token = token
  )
  check(joinResult.isSuccess) { "Join failed" }

  videoHelper.startVideo()
  audioHelper.startAudio()
}
```
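
The function above reads `joinResult.isSuccess` as soon as `joinSession` returns, which only works if the call waits for the join outcome. If the underlying client reports that outcome through a callback instead, a small adapter can turn it into a suspending call. This is a minimal sketch: `JoinCallback`, `CallbackSessionClient`, `JoinResult`, and `awaitJoin` are hypothetical names, not Zoom SDK types.

```kotlin
import java.util.concurrent.atomic.AtomicBoolean
import kotlin.coroutines.*

// Hypothetical callback interface; not a Zoom SDK type.
interface JoinCallback {
  fun onJoined()
  fun onError(code: Int)
}

// Hypothetical client that reports the join outcome through a callback.
interface CallbackSessionClient {
  fun join(sessionName: String, userName: String, token: String, callback: JoinCallback)
}

// Hypothetical result type exposing the isSuccess flag used by the join function.
data class JoinResult(val isSuccess: Boolean, val errorCode: Int? = null)

// Suspends until the first callback fires, then returns that outcome.
suspend fun CallbackSessionClient.awaitJoin(
  sessionName: String,
  userName: String,
  token: String
): JoinResult = suspendCoroutine { cont ->
  // A continuation may be resumed only once, so later callbacks are ignored.
  val resumed = AtomicBoolean(false)
  join(sessionName, userName, token, object : JoinCallback {
    override fun onJoined() {
      if (resumed.compareAndSet(false, true)) cont.resume(JoinResult(isSuccess = true))
    }

    override fun onError(code: Int) {
      if (resumed.compareAndSet(false, true)) {
        cont.resume(JoinResult(isSuccess = false, errorCode = code))
      }
    }
  })
}
```

`suspendCoroutine` keeps the sketch dependent only on the standard library, but it does not react to cancellation. In an app that already uses `kotlinx.coroutines`, `suspendCancellableCoroutine` is likely the better fit.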

## Notes

- Start local video and audio only after the join succeeds.
- Request camera and microphone permissions explicitly, and handle denial of each one explicitly.
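
One way to enforce both notes is a small gate that starts each media type only when the session is joined and the matching permission is granted, in whichever order those events arrive. This is a minimal sketch: `MediaKind`, `LocalMediaGate`, and its methods are hypothetical names, and it assumes all calls happen on one thread (for example, the main thread).

```kotlin
// Hypothetical media types, one per runtime permission.
enum class MediaKind { CAMERA, MICROPHONE }

// Hypothetical helper; assumes single-threaded use.
class LocalMediaGate(
  private val start: (MediaKind) -> Unit,
  private val onDenied: (MediaKind) -> Unit
) {
  private var joined = false
  private val granted = mutableSetOf<MediaKind>()
  private val started = mutableSetOf<MediaKind>()

  // Call once the join is confirmed.
  fun onJoinSucceeded() {
    joined = true
    startReadyMedia()
  }

  // Call with the result of each permission request.
  fun onPermissionResult(kind: MediaKind, isGranted: Boolean) {
    if (isGranted) {
      granted.add(kind)
      startReadyMedia()
    } else {
      // Denial is reported to the caller instead of being ignored.
      granted.remove(kind)
      onDenied(kind)
    }
  }

  // Reset session state so a later join can start media again.
  fun onSessionLeft() {
    joined = false
    started.clear()
  }

  // Starts each granted media type at most once per session.
  private fun startReadyMedia() {
    if (!joined) return
    for (kind in granted) {
      if (started.add(kind)) start(kind)
    }
  }
}
```

In this sketch, `start` would map `CAMERA` to `videoHelper.startVideo()` and `MICROPHONE` to `audioHelper.startAudio()`. Tracking the two permissions separately lets a user who denies the camera still join with audio.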
