# Android Reference Map

## Docs anchors

- Getting started and integration: https://developers.zoom.us/docs/video-sdk/android/
- API surface index: https://marketplacefront.zoom.us/sdk/custom/android/index.html

## API areas to focus on

- Session lifecycle and join context
- Audio/video helpers
- Participant/user helpers
- Share/chat/command channels
- Raw data interfaces and delegates

## Crawl summary

- Reference pages crawled: 650
- Docs pages crawled: 23 (22 persisted as Markdown files)
