# Android Environment Variables

| Variable | Required | Used for | Where to find |
| --- | --- | --- | --- |
| `ZOOM_VIDEO_SDK_KEY` | Yes | Key half of the Video SDK credential pair | Zoom Marketplace -> Video SDK app -> App Credentials |
| `ZOOM_VIDEO_SDK_SECRET` | Yes (server only) | Token/JWT signing | Zoom Marketplace -> Video SDK app -> App Credentials |
| `VIDEO_SDK_TOKEN_ENDPOINT` | Yes | URL the Android app calls to fetch a token | Your backend deployment config |
| `VIDEO_SDK_SESSION_NAME` | Runtime | Session/topic ID | Generated by your app workflow |
| `VIDEO_SDK_USER_NAME` | Runtime | Display name in the session | Derived from the app user's profile |
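
The `Required` column can be enforced with a small backend or build-time check. This is a minimal sketch, assuming the values arrive as process environment variables; `load_required` and `client_safe` are hypothetical helpers, not part of the Video SDK.

```python
import os
from typing import Dict, Mapping

# Variables marked "Yes" in the table.
REQUIRED = (
    "ZOOM_VIDEO_SDK_KEY",
    "ZOOM_VIDEO_SDK_SECRET",
    "VIDEO_SDK_TOKEN_ENDPOINT",
)
# Variables marked "server only": these must not reach the Android app.
SERVER_ONLY = frozenset({"ZOOM_VIDEO_SDK_SECRET"})


def load_required(env: Mapping[str, str] = os.environ) -> Dict[str, str]:
    """Hypothetical helper: fail fast if a required value is missing or empty."""
    missing = [name for name in REQUIRED if not env.get(name)]
    if missing:
        raise RuntimeError("Missing environment variables: " + ", ".join(missing))
    return {name: env[name] for name in REQUIRED}


def client_safe(config: Mapping[str, str]) -> Dict[str, str]:
    """Hypothetical helper: drop server-only values before building app config."""
    return {k: v for k, v in config.items() if k not in SERVER_ONLY}
```

The `Runtime` variables are left out of the check because their values depend on the session and the user, so they are not known at startup.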

## Runtime-only values

- `VIDEO_SDK_TOKEN` should be short-lived and generated server-side, so that `ZOOM_VIDEO_SDK_SECRET` never ships in the Android app.
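
A minimal sketch of what the backend behind `VIDEO_SDK_TOKEN_ENDPOINT` might do to mint this token, assuming an HS256-signed JWT. The claim names (`app_key`, `tpc`, `role_type`, `version`), the role values, and the one-hour lifetime are assumptions to check against the current Video SDK authorization docs; `make_video_sdk_token` is a hypothetical helper.

```python
import base64
import hashlib
import hmac
import json
import time
from typing import Optional


def _b64url(data: bytes) -> str:
    """Base64url-encode without padding, as JWT segments require."""
    return base64.urlsafe_b64encode(data).rstrip(b"=").decode("ascii")


def make_video_sdk_token(
    key: str,
    secret: str,
    session_name: str,
    role: int = 0,  # Assumption: 0 = participant, 1 = host.
    ttl_seconds: int = 3600,  # Assumption: one hour counts as short-lived.
    now: Optional[int] = None,
) -> str:
    """Hypothetical helper: build and sign an HS256 JWT on the server."""
    issued_at = int(time.time()) if now is None else now
    header = {"alg": "HS256", "typ": "JWT"}
    # Assumption: claim names expected by the Video SDK; verify before use.
    payload = {
        "app_key": key,  # ZOOM_VIDEO_SDK_KEY
        "tpc": session_name,  # VIDEO_SDK_SESSION_NAME
        "role_type": role,
        "version": 1,
        "iat": issued_at,
        "exp": issued_at + ttl_seconds,
    }
    signing_input = ".".join(
        _b64url(json.dumps(part, separators=(",", ":")).encode("utf-8"))
        for part in (header, payload)
    )
    # ZOOM_VIDEO_SDK_SECRET is only the HMAC key; it is not embedded in the token.
    signature = hmac.new(
        secret.encode("utf-8"), signing_input.encode("ascii"), hashlib.sha256
    ).digest()
    return signing_input + "." + _b64url(signature)
```

The endpoint should authenticate the caller before returning a token. A maintained JWT library is usually preferable to hand-rolled signing in production.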
