# Android Versioning and Compatibility

## Package evidence

- SDK package: `zoom-video-sdk-android-2.5.0.zip`
- Internal version: `v2.5.0 (37500)`
- Package includes `mobilertc.aar` and sample modules.
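
These facts can be checked automatically before a build. A minimal sketch, assuming other releases keep the same archive-name and internal-version formats shown above and that you supply the internal version string yourself; `check_package` and `check_zip` are hypothetical helpers, not part of the SDK.

```python
import re
import zipfile
from pathlib import Path, PurePosixPath

# Assumption: these formats are inferred from the 2.5.0 package and may change.
PACKAGE_RE = re.compile(r"zoom-video-sdk-android-(\d+\.\d+\.\d+)\.zip")
INTERNAL_RE = re.compile(r"v(\d+\.\d+\.\d+) \((\d+)\)")


def check_package(package_name: str, internal_version: str, entries: list[str]) -> list[str]:
    """Hypothetical helper: return a list of problems (empty means consistent)."""
    package = PACKAGE_RE.fullmatch(package_name)
    internal = INTERNAL_RE.fullmatch(internal_version)
    if package is None or internal is None:
        return ["unrecognized package name or internal version format"]

    problems = []
    # The version in the file name should match the internal version.
    if package.group(1) != internal.group(1):
        problems.append(f"version mismatch: {package.group(1)} vs {internal.group(1)}")
    # Match on the base name so the folder layout inside the zip does not matter.
    if not any(PurePosixPath(entry).name == "mobilertc.aar" for entry in entries):
        problems.append("mobilertc.aar not found")
    return problems


def check_zip(path: str, internal_version: str) -> list[str]:
    """Hypothetical helper: run check_package against a downloaded archive."""
    with zipfile.ZipFile(path) as archive:
        return check_package(Path(path).name, internal_version, archive.namelist())
```

For example, a CI step could call `check_zip("zoom-video-sdk-android-2.5.0.zip", "v2.5.0 (37500)")` and fail the build if the returned list is not empty.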

## Compatibility notes

- Keep the app and the backend token logic aligned with the same Video SDK release family.
- Expect methods to be added or renamed across releases; pin the SDK version for each release train.
- Revalidate ProGuard/R8 rules and permissions on every SDK upgrade.
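
One way to start the upgrade revalidation is to diff the old and new `mobilertc.aar`. An AAR is a zip archive that contains `AndroidManifest.xml` and may contain a `proguard.txt` with consumer rules. A minimal sketch that compares those two files; `read_aar` and `diff_aars` are hypothetical helpers.

```python
import xml.etree.ElementTree as ET
import zipfile

ANDROID_NAME = "{http://schemas.android.com/apk/res/android}name"
PERMISSION_TAGS = ("uses-permission", "uses-permission-sdk-23")


def read_aar(aar):
    """Hypothetical helper: return (permissions, rule_lines) from an AAR path or file object."""
    with zipfile.ZipFile(aar) as archive:
        manifest = ET.fromstring(archive.read("AndroidManifest.xml"))
        # An AAR may bundle consumer rules in proguard.txt.
        rules = ""
        if "proguard.txt" in archive.namelist():
            rules = archive.read("proguard.txt").decode("utf-8")

    permissions = {
        element.get(ANDROID_NAME)
        for element in manifest.iter()
        if element.tag in PERMISSION_TAGS and element.get(ANDROID_NAME)
    }
    # Ignore blank lines and full-line comments.
    stripped = (line.strip() for line in rules.splitlines())
    rule_lines = {line for line in stripped if line and not line.startswith("#")}
    return permissions, rule_lines


def diff_aars(old_aar, new_aar):
    """Hypothetical helper: report what the new AAR adds or removes."""
    old_permissions, old_rules = read_aar(old_aar)
    new_permissions, new_rules = read_aar(new_aar)
    return {
        "permissions_added": sorted(new_permissions - old_permissions),
        "permissions_removed": sorted(old_permissions - new_permissions),
        "rule_lines_added": sorted(new_rules - old_rules),
        "rule_lines_removed": sorted(old_rules - new_rules),
    }
```

The rule comparison is line-based, so it only flags changes for review. It does not cover rules kept in the app's own ProGuard/R8 files and does not replace testing a minified release build.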

## Contradictions or drift to watch

- The changelog links to external support portal pages instead of including detailed notes in the package.
- A crawl of the docs subpages may have missed dynamically rendered pages; confirm details against the official docs at build time.
