# Android High-Level Scenarios

## 1. Telehealth mobile room

- Patient and provider join the same session, identified by a topic tied to the appointment.
- App renders role-specific controls (mute/video/share).
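
A minimal sketch of the app-side logic for this scenario: both clients derive the same topic from the appointment, and the UI picks controls by role. The `TelehealthRoom` class, the `appt-` prefix, and the rule that only providers can share are assumptions for illustration, not part of the Zoom Video SDK.

```java
import java.util.EnumSet;
import java.util.Locale;
import java.util.Set;

// Hypothetical app-side helper; these names are not Zoom Video SDK APIs.
final class TelehealthRoom {
    enum Role { PATIENT, PROVIDER }

    enum Control { MUTE, VIDEO, SHARE }

    private TelehealthRoom() {}

    // Normalizes the ID so both clients compute an identical topic.
    // The "appt-" prefix is an assumed naming convention.
    static String topicFor(String appointmentId) {
        String id = appointmentId.trim().toLowerCase(Locale.ROOT);
        if (id.isEmpty()) {
            throw new IllegalArgumentException("appointmentId is required");
        }
        return "appt-" + id;
    }

    // Assumed policy: providers get every control, patients cannot share.
    static Set<Control> controlsFor(Role role) {
        return role == Role.PROVIDER
                ? EnumSet.allOf(Control.class)
                : EnumSet.of(Control.MUTE, Control.VIDEO);
    }
}
```

Hiding a button only shapes the UI, so the role should come from the backend rather than from user input. An opaque appointment ID also keeps patient details out of the topic.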

## 2. Creator live session app

- Host and co-host get moderation controls, including a hand-raise queue.
- Participant tiles update in response to session events.
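
One way to model this is a small state holder that session callbacks feed into, keeping the tile list and a first-in, first-out hand-raise queue consistent. This is a sketch: `LiveSessionState`, its `on...` methods, and the `Role` values are hypothetical app code that would be wired to whatever events the app receives.

```java
import java.util.ArrayList;
import java.util.Iterator;
import java.util.LinkedHashSet;
import java.util.List;
import java.util.Optional;
import java.util.Set;

// Hypothetical state holder; method names are not Zoom Video SDK callbacks.
final class LiveSessionState {
    enum Role { HOST, CO_HOST, VIEWER }

    // LinkedHashSet keeps arrival order and ignores duplicate events.
    private final Set<String> tiles = new LinkedHashSet<>();
    private final Set<String> raisedHands = new LinkedHashSet<>();

    void onJoined(String userId) {
        tiles.add(userId);
    }

    // Leaving removes the tile and any pending hand raise.
    void onLeft(String userId) {
        tiles.remove(userId);
        raisedHands.remove(userId);
    }

    // Ignores raises from users who are not currently in the session.
    void onHandRaised(String userId) {
        if (tiles.contains(userId)) {
            raisedHands.add(userId);
        }
    }

    void onHandLowered(String userId) {
        raisedHands.remove(userId);
    }

    // Only moderators may dequeue the user who has waited longest.
    Optional<String> takeNextSpeaker(Role caller) {
        if (caller == Role.VIEWER || raisedHands.isEmpty()) {
            return Optional.empty();
        }
        Iterator<String> it = raisedHands.iterator();
        String next = it.next();
        it.remove();
        return Optional.of(next);
    }

    // Returns a copy so the UI renders a stable snapshot.
    List<String> tiles() {
        return new ArrayList<>(tiles);
    }
}
```

The class is not thread-safe, so all events would need to be delivered to it on a single thread, such as the main thread.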

## 3. Support escalation with media

- Customer support app escalates from chat to live video.
- Session context and metadata carry over from the CRM record.
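
The handoff can be sketched as a step that turns a CRM record into a session topic plus a small metadata map. The field names (`caseId`, `customerName`, `product`, `priority`), the `support-` prefix, and the `Escalation` class are assumptions; a real CRM schema will differ.

```java
import java.util.Arrays;
import java.util.Collections;
import java.util.LinkedHashMap;
import java.util.List;
import java.util.Map;

// Hypothetical handoff object built when chat escalates to video.
final class Escalation {
    // Assumed CRM field names; only these are copied into the metadata.
    private static final List<String> ALLOWED_FIELDS =
            Arrays.asList("customerName", "product", "priority");

    final String topic;
    final Map<String, String> metadata;

    private Escalation(String topic, Map<String, String> metadata) {
        this.topic = topic;
        this.metadata = Collections.unmodifiableMap(metadata);
    }

    static Escalation fromCrmRecord(Map<String, String> crmRecord) {
        String caseId = crmRecord.get("caseId");
        if (caseId == null || caseId.isEmpty()) {
            throw new IllegalArgumentException("caseId is required");
        }
        // Copy allowlisted fields that are present; skip everything else.
        Map<String, String> metadata = new LinkedHashMap<>();
        for (String field : ALLOWED_FIELDS) {
            String value = crmRecord.get(field);
            if (value != null) {
                metadata.put(field, value);
            }
        }
        // The "support-" prefix is an assumed naming convention.
        return new Escalation("support-" + caseId, metadata);
    }
}
```

An allowlist means fields added to the CRM later do not reach the video session until someone opts them in.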

## 4. Field operations collaboration

- On-site staff share their camera feed with remote experts.
- App optionally captures snapshots and logs, recording them on an event timeline.
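
A minimal sketch of such a timeline, assuming entries are stamped relative to session start and snapshots are opt-in. `EventTimeline`, its entry format, and the injected clock are hypothetical; the sketch stores only a reference to each snapshot and leaves frame capture to the app.

```java
import java.util.ArrayList;
import java.util.List;
import java.util.function.LongSupplier;

// Hypothetical timeline; not a Zoom Video SDK type.
final class EventTimeline {
    private final LongSupplier clockMillis;
    private final long startMillis;
    private final boolean snapshotsEnabled;
    private final List<String> entries = new ArrayList<>();

    EventTimeline(LongSupplier clockMillis, boolean snapshotsEnabled) {
        this.clockMillis = clockMillis;
        this.startMillis = clockMillis.getAsLong();
        this.snapshotsEnabled = snapshotsEnabled;
    }

    // Appends an entry in an assumed "+<offset>ms <message>" format.
    void log(String message) {
        long offset = clockMillis.getAsLong() - startMillis;
        entries.add("+" + offset + "ms " + message);
    }

    // Records a snapshot reference only when snapshots are enabled.
    boolean recordSnapshot(String fileRef) {
        if (!snapshotsEnabled) {
            return false;
        }
        log("snapshot " + fileRef);
        return true;
    }

    // Returns a copy of the entries in the order they were recorded.
    List<String> entries() {
        return new ArrayList<>(entries);
    }
}
```

On Android, passing `SystemClock::elapsedRealtime` as the clock keeps offsets monotonic even if the device's wall clock changes mid-session.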

## 5. Education small-group Android client

- Layouts adapt to the active speaker and to breakout-like flows.
- UI surfaces the local recording policy and consent state.
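
Both decisions can be sketched as pure functions of session state that the UI re-evaluates on each event. `ClassroomUi`, its enums, the grid layout for small groups, and the rule that every participant must consent are assumptions for illustration; the actual consent rule depends on the institution's policy.

```java
import java.util.Collection;

// Hypothetical UI rules; not Zoom Video SDK types.
final class ClassroomUi {
    enum Layout { GRID, ACTIVE_SPEAKER }

    enum Consent { PENDING, GRANTED, DECLINED }

    enum RecordingState { DISABLED_BY_POLICY, CONSENT_DECLINED, AWAITING_CONSENT, ALLOWED }

    private ClassroomUi() {}

    // Assumed rule: small groups use a grid; the main room features the speaker, if any.
    static Layout layoutFor(boolean inSmallGroup, String activeSpeakerId) {
        return inSmallGroup || activeSpeakerId == null ? Layout.GRID : Layout.ACTIVE_SPEAKER;
    }

    // Assumed rule: policy is checked first, then every participant must grant consent.
    static RecordingState recordingState(boolean policyAllows, Collection<Consent> consents) {
        if (!policyAllows) {
            return RecordingState.DISABLED_BY_POLICY;
        }
        if (consents.contains(Consent.DECLINED)) {
            return RecordingState.CONSENT_DECLINED;
        }
        // No responses yet is treated the same as a pending response.
        if (consents.isEmpty() || consents.contains(Consent.PENDING)) {
            return RecordingState.AWAITING_CONSENT;
        }
        return RecordingState.ALLOWED;
    }
}
```

Returning a distinct state rather than a boolean lets the UI explain why recording is unavailable.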
