# Android Common Issues

## Token invalid / join fails

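- Verify that the backend issued the token and signed it with the correct Video SDK key and secret.
- Confirm that the token's session name matches the session being joined, its role claims are correct, and the current time falls inside its expiration window.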
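
The claim checks can be sketched as a small debug helper. This minimal sketch assumes the token is a JWT whose payload carries the session name in `tpc`, the role in `role_type`, and the expiry in `exp` (seconds since the epoch). Confirm those claim names against the Video SDK authorization docs. `TokenCheck` and its methods are hypothetical names, not SDK APIs.

```java
import java.nio.charset.StandardCharsets;
import java.util.ArrayList;
import java.util.Base64;
import java.util.List;
import java.util.regex.Matcher;
import java.util.regex.Pattern;

/** Hypothetical debug helper: inspects JWT claims without verifying the signature. */
final class TokenCheck {
    private TokenCheck() {}

    /** Returns a list of problems; an empty list means the checked claims look consistent. */
    static List<String> diagnose(String jwt, String sessionName, int expectedRole, long nowSeconds) {
        List<String> problems = new ArrayList<>();
        String[] parts = jwt.split("\\.");
        if (parts.length != 3) {
            problems.add("token is not a three-part JWT");
            return problems;
        }

        String payload;
        try {
            payload = new String(Base64.getUrlDecoder().decode(parts[1]), StandardCharsets.UTF_8);
        } catch (IllegalArgumentException e) {
            problems.add("payload is not valid Base64url");
            return problems;
        }

        // Assumption: claim names are "tpc", "role_type", and "exp".
        if (!sessionName.equals(claim(payload, "tpc"))) {
            problems.add("session name does not match");
        }
        if (!String.valueOf(expectedRole).equals(claim(payload, "role_type"))) {
            problems.add("role claim does not match");
        }
        String exp = claim(payload, "exp");
        if (exp == null || !exp.matches("\\d{1,18}")) {
            problems.add("expiry is missing or not a number");
        } else if (Long.parseLong(exp) <= nowSeconds) {
            problems.add("token has expired");
        }
        return problems;
    }

    /** Extracts a simple string or integer claim by regex; not a full JSON parser. */
    private static String claim(String json, String name) {
        Pattern pattern = Pattern.compile(
                "\"" + Pattern.quote(name) + "\"\\s*:\\s*(?:\"([^\"]*)\"|(-?\\d+))");
        Matcher matcher = pattern.matcher(json);
        if (!matcher.find()) {
            return null;
        }
        return matcher.group(1) != null ? matcher.group(1) : matcher.group(2);
    }
}
```

The helper never touches the SDK secret, so it cannot detect a token signed with the wrong key. Check the signature on the backend. On Android, `java.util.Base64` is available from API level 26.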

## Local video/audio not starting

- Check the `CAMERA` and `RECORD_AUDIO` runtime permissions and OS-level privacy controls, such as the system camera and microphone toggles.
- Start local video and audio only after the join succeeds.
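
The join result and the permission result can arrive in either order, so one option is to start media only once both have succeeded. This is a minimal sketch with hypothetical names (`MediaStartGate` and its methods). It assumes the app forwards its join, leave, and permission callbacks on a single thread and wraps the real SDK start calls in a `Runnable`.

```java
/** Hypothetical gate: runs the media start action once per join, after both conditions hold. */
final class MediaStartGate {
    private final Runnable startMedia; // Assumption: wraps the SDK calls that start video/audio.
    private boolean joined;
    private boolean permissionsGranted;
    private boolean started;

    MediaStartGate(Runnable startMedia) {
        this.startMedia = startMedia;
    }

    /** Call from the join-success callback. */
    void onJoined() {
        joined = true;
        startIfReady();
    }

    /** Call with true only when both camera and microphone permissions are granted. */
    void onPermissionsResult(boolean granted) {
        permissionsGranted = granted;
        startIfReady();
    }

    /** Call from the leave callback so the next join can start media again. */
    void onLeft() {
        joined = false;
        started = false;
    }

    private void startIfReady() {
        // The started flag prevents duplicate starts when callbacks repeat.
        if (joined && permissionsGranted && !started) {
            started = true;
            startMedia.run();
        }
    }
}
```

The class has no locking, so post every callback to the same thread (for example, the main thread) before calling it.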

## Remote tiles not updating

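- Validate event listener registration order: a listener registered after the join misses any events that fired before it was added.
- Drive tile updates from participant and media events, not from a static snapshot of the participant list.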
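
Event-driven tile state might look like the following sketch, where each participant or media event updates one store and triggers a re-render. `TileStore` and its method names are hypothetical. The sketch assumes the app's SDK listener forwards events with a stable string user ID on a single thread.

```java
import java.util.Collections;
import java.util.LinkedHashMap;
import java.util.Map;
import java.util.function.Consumer;

/** Hypothetical store mapping user ID to "video on", kept in join order. */
final class TileStore {
    private final Map<String, Boolean> videoOnByUser = new LinkedHashMap<>();
    private final Consumer<Map<String, Boolean>> render; // Assumption: updates the tile UI.

    TileStore(Consumer<Map<String, Boolean>> render) {
        this.render = render;
    }

    /** Adds a tile; a repeated join event for a known user is ignored. */
    void onUserJoined(String userId, boolean videoOn) {
        if (videoOnByUser.putIfAbsent(userId, videoOn) == null) {
            publish();
        }
    }

    /** Removes the tile if it exists. */
    void onUserLeft(String userId) {
        if (videoOnByUser.remove(userId) != null) {
            publish();
        }
    }

    /** Updates a known user; events for unknown or departed users are ignored. */
    void onVideoStatusChanged(String userId, boolean videoOn) {
        Boolean previous = videoOnByUser.replace(userId, videoOn);
        if (previous != null && previous != videoOn) {
            publish();
        }
    }

    private void publish() {
        // Hand the UI a read-only copy so later events cannot mutate what it is drawing.
        render.accept(Collections.unmodifiableMap(new LinkedHashMap<>(videoOnByUser)));
    }
}
```

Register the listener that feeds the store before joining. If you also read the participant list once after the join, pass each entry through `onUserJoined`, which ignores users the store already tracks.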

## Build problems after SDK upgrade

- Recheck dependency version conflicts (for example, with Gradle's `dependencies` task) and packaging options.
- Revisit R8/ProGuard keep rules and the ABI packaging configuration for native libraries.
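
One way to spot an ABI packaging problem is to inspect the built APK, which is a ZIP archive that stores native libraries under `lib/<abi>/`. This desktop-side sketch reports libraries that are present for some ABIs but missing for others. `AbiCheck` and its methods are hypothetical names, and the sketch assumes every packaged ABI should contain the same set of libraries.

```java
import java.io.IOException;
import java.util.Collection;
import java.util.List;
import java.util.Map;
import java.util.Set;
import java.util.TreeMap;
import java.util.TreeSet;
import java.util.stream.Collectors;
import java.util.zip.ZipEntry;
import java.util.zip.ZipFile;

/** Hypothetical helper that compares native libraries across the ABIs in an APK. */
final class AbiCheck {
    private AbiCheck() {}

    /** Lists every entry name in the APK. */
    static List<String> entries(String apkPath) throws IOException {
        try (ZipFile zip = new ZipFile(apkPath)) {
            return zip.stream().map(ZipEntry::getName).collect(Collectors.toList());
        }
    }

    /** Maps each incomplete ABI to the libraries that only other ABIs contain. */
    static Map<String, Set<String>> missingLibraries(Collection<String> entryNames) {
        Map<String, Set<String>> libsByAbi = new TreeMap<>();
        Set<String> allLibs = new TreeSet<>();
        for (String name : entryNames) {
            String[] parts = name.split("/");
            // Keep only entries shaped like lib/<abi>/<file>.so.
            if (parts.length == 3 && parts[0].equals("lib") && parts[2].endsWith(".so")) {
                libsByAbi.computeIfAbsent(parts[1], abi -> new TreeSet<>()).add(parts[2]);
                allLibs.add(parts[2]);
            }
        }

        // Assumption: every ABI should ship the union of all libraries found.
        Map<String, Set<String>> missing = new TreeMap<>();
        for (Map.Entry<String, Set<String>> entry : libsByAbi.entrySet()) {
            Set<String> gap = new TreeSet<>(allLibs);
            gap.removeAll(entry.getValue());
            if (!gap.isEmpty()) {
                missing.put(entry.getKey(), gap);
            }
        }
        return missing;
    }
}
```

Call `AbiCheck.missingLibraries(AbiCheck.entries(path))` on builds from before and after the upgrade and compare the results. An ABI that appears in the output may be incomplete, so either restore its libraries or exclude it from packaging.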
