# Video SDK Flutter 5-Minute Preflight Runbook

Use this before deep debugging.

## Skill Doc Standard Note

- Skill entrypoint is `SKILL.md`.
- This runbook is an operational convention (recommended), not a required skill file.
- SDK/API names can drift between versions; validate current names against the official docs or `raw-docs/` before release.

## 1) Confirm Integration Surface

- Confirm this is a Video SDK custom session flow for Flutter (not Meeting SDK).
- Verify UI/state are driven by session events, not meeting semantics.
- Wrapper platforms require JS/native bridge synchronization checks.

## 2) Confirm Required Credentials

- Video SDK app credentials (SDK Key/Secret) are stored server-side, never shipped in the app bundle.
- The session JWT is generated by the backend.
- Session fields (`sessionName`, `userName`, role type) are resolved before join.
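
A minimal sketch of backend token issuance, assuming HS256 signing. The claim names (`app_key`, `tpc`, `role_type`, `version`), the role values, and the two-hour lifetime are assumptions to validate against the current auth docs; `make_session_token` is a hypothetical helper.

```python
import base64
import hashlib
import hmac
import json
import time


def b64url(data: bytes) -> str:
    """Base64url-encode without padding, as JWT segments require."""
    return base64.urlsafe_b64encode(data).rstrip(b"=").decode("ascii")


def make_session_token(sdk_key, sdk_secret, session_name, role_type,
                       ttl_s=7200, now=None):
    """Hypothetical helper: build an HS256-signed session JWT server-side."""
    if not session_name:
        raise ValueError("sessionName must be resolved before signing")
    if role_type not in (0, 1):  # Assumption: 0 = participant, 1 = host.
        raise ValueError("unexpected role type")

    iat = int(time.time()) if now is None else now
    header = {"alg": "HS256", "typ": "JWT"}
    # Assumption: claim names below; confirm against the current docs.
    payload = {
        "app_key": sdk_key,
        "tpc": session_name,
        "role_type": role_type,
        "version": 1,
        "iat": iat,
        "exp": iat + ttl_s,
    }
    signing_input = ".".join(
        b64url(json.dumps(part, separators=(",", ":")).encode("utf-8"))
        for part in (header, payload)
    )
    signature = hmac.new(
        sdk_secret.encode("utf-8"), signing_input.encode("ascii"), hashlib.sha256
    ).digest()
    return f"{signing_input}.{b64url(signature)}"
```

Only the resulting token leaves the backend; the secret is used for signing and is not embedded in the payload.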

## 3) Confirm Lifecycle Order

1. Initialize SDK client/context and register event listeners.
2. Generate/fetch session token from backend.
3. Join session and establish media streams.
4. Handle participant/media/control events during active session.
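
The ordering above can be sketched as a small model (Python for brevity; port the shape to Dart). `FakeClient`, its methods, and the `session_joined` event name are hypothetical stand-ins, not Zoom SDK API. The point is that a listener added after join can miss the first events.

```python
class FakeClient:
    """Hypothetical stand-in for the SDK client; not the real API."""

    def __init__(self):
        self.ready = False
        self.listeners = []

    def initialize(self):
        self.ready = True

    def add_listener(self, fn):
        self.listeners.append(fn)

    def join(self, token, session_name, user_name):
        if not self.ready:
            raise RuntimeError("join called before initialize")
        if not token:
            raise ValueError("missing session token")
        # Only listeners registered by now see this event.
        for fn in self.listeners:
            fn("session_joined")  # Hypothetical event name.


def start_session(client, fetch_token, on_event, session_name, user_name):
    client.initialize()                          # Step 1: init context
    client.add_listener(on_event)                # Step 1: listen before join
    token = fetch_token(session_name)            # Step 2: backend token
    client.join(token, session_name, user_name)  # Step 3: join


events = []
start_session(FakeClient(), lambda name: "placeholder-token",
              events.append, "demo", "alice")
print(events)  # ['session_joined']
```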

## 4) Confirm Event/State Handling

- Keep participant state keyed by user/session IDs.
- Reconcile subscribe/unsubscribe transitions for video/audio/share streams.
- Treat reconnect and device-change events as first-class state transitions.
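
One way to model these rules is a single function that applies each event to keyed state. This is a sketch: the event names and fields are hypothetical, and it assumes a fresh roster can be read after a reconnect.

```python
from dataclasses import dataclass, field


@dataclass
class SessionState:
    status: str = "connected"
    devices: dict = field(default_factory=dict)  # device kind -> device ID
    streams: dict = field(default_factory=dict)  # (session, user) -> media set


def apply_event(state, event):
    """Mutate state for one event. Event names/fields are hypothetical."""
    kind = event["type"]
    if kind == "reconnecting":
        state.status = "reconnecting"
    elif kind == "reconnected":
        state.status = "connected"
        # Assumption: a fresh roster is available; it replaces stale entries.
        state.streams = {k: set(m) for k, m in event["roster"].items()}
    elif kind == "device_changed":
        state.devices[event["device_kind"]] = event["device_id"]
    elif kind in ("user_joined", "user_left", "subscribe", "unsubscribe"):
        key = (event["session_id"], event["user_id"])
        if kind == "user_joined":
            state.streams.setdefault(key, set())
        elif kind == "user_left":
            state.streams.pop(key, None)
        elif key in state.streams:  # Ignore stream events for unknown users.
            if kind == "subscribe":
                state.streams[key].add(event["media"])
            else:
                state.streams[key].discard(event["media"])
```

Storing media kinds in a set makes duplicate subscribe or unsubscribe callbacks harmless, and a late event cannot bring back a user who already left.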

## 5) Confirm Cleanup + Upgrade Posture

- Leave/end session and release helper/client resources.
- Remove listeners to avoid duplicate callbacks on rejoin.
- Re-check Flutter wrapper and native SDK version compatibility before deploying updates.
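
A minimal sketch of the cleanup rules: record an undo action each time a resource is acquired, then unwind them in reverse order. `FakeBus` and the logged step names are hypothetical; `contextlib.ExitStack` stands in for whatever disposal list the app keeps.

```python
from contextlib import ExitStack


class FakeBus:
    """Hypothetical event source; not the real SDK listener API."""

    def __init__(self):
        self.handlers = []

    def listen(self, fn):
        self.handlers.append(fn)
        return lambda: self.handlers.remove(fn)  # Undo action for this listener.


bus, log = FakeBus(), []
cleanup = ExitStack()

# Register each undo action right after acquiring the resource.
cleanup.callback(log.append, "release_client")  # Acquired first, released last.
cleanup.callback(bus.listen(lambda event: None))
cleanup.callback(log.append, "leave_session")

cleanup.close()  # Runs callbacks last-in, first-out.
cleanup.close()  # Nothing is left on the stack, so this does nothing.
print(log, len(bus.handlers))  # ['leave_session', 'release_client'] 0
```

Use a fresh cleanup list per join so each rejoin starts with zero leftover listeners.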

## 6) Quick Probes

- Token issuance and join succeed end-to-end at least once.
- Audio/video publish and subscribe operations complete and fire their expected callbacks.
- Leave/rejoin works without leaking listeners or stream state.
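
The leave/rejoin probe can be sketched as a baseline comparison. It assumes the app can report its own resource counts; `probe_rejoin` and the `join`, `leave`, and `snapshot` callables are hypothetical.

```python
def probe_rejoin(join, leave, snapshot, cycles=3):
    """Hypothetical probe: return (cycle, growth) for counts above baseline."""
    baseline = snapshot()
    leaks = []
    for cycle in range(1, cycles + 1):
        join()
        leave()
        growth = {
            name: count - baseline.get(name, 0)
            for name, count in snapshot().items()
            if count > baseline.get(name, 0)
        }
        if growth:
            leaks.append((cycle, growth))
    return leaks


# Simulated app whose leave path forgets to remove its listener.
counts = {"listeners": 0, "streams": 0}


def fake_join():
    counts["listeners"] += 1
    counts["streams"] += 1


def fake_leave():
    counts["streams"] -= 1


report = probe_rejoin(fake_join, fake_leave, lambda: dict(counts), cycles=2)
print(report)  # [(1, {'listeners': 1}), (2, {'listeners': 2})]
```

An empty report means every tracked count returned to its baseline; growth on each cycle points at a missing cleanup step.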

## 7) Fast Decision Tree

- Join fails immediately -> invalid/expired token, or join fields that do not match the token.
- Media state stuck -> listeners bound late or out of order, or a permission/device problem.
- Inconsistent behavior after update -> version mismatch between the Flutter wrapper and the native SDK.
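
For the immediate join failure branch, a quick local check is to decode the token payload and compare it with the join fields. This sketch does not verify the signature; `triage_token` is a hypothetical helper, and `tpc` as the session name claim is an assumption to confirm against the docs.

```python
import base64
import json
import time


def triage_token(token, session_name, now=None):
    """Hypothetical helper: list likely join blockers (no signature check)."""
    now = time.time() if now is None else now
    try:
        segment = token.split(".")[1]
        padded = segment + "=" * (-len(segment) % 4)  # Restore base64 padding.
        claims = json.loads(base64.urlsafe_b64decode(padded))
    except (IndexError, ValueError):
        return ["malformed token"]
    if not isinstance(claims, dict):
        return ["malformed token"]

    problems = []
    exp = claims.get("exp")
    if not isinstance(exp, (int, float)) or exp <= now:
        problems.append("expired or missing exp")
    # Assumption: `tpc` carries the session name.
    if claims.get("tpc") != session_name:
        problems.append("session name mismatch")
    return problems
```

If the list comes back empty and join still fails, check the signing key and secret on the backend next.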

## 8) Source Checkpoints

### Official docs

- https://developers.zoom.us/docs/video-sdk/flutter/
- https://marketplacefront.zoom.us/sdk/custom/flutter/index.html

### Raw docs in repo

- `raw-docs/developers.zoom.us/docs/video-sdk/flutter/`
- `raw-docs/marketplacefront.zoom.us/sdk/video-sdk/flutter/`
