---
name: zoom-video-sdk-flutter
description: |
  Zoom Video SDK for Flutter. Use when building custom video session apps in Flutter with
  flutter_zoom_videosdk, event-driven architecture, session lifecycle handling, and mobile
  platform integration patterns.
user-invocable: false
triggers:
  - video sdk flutter
  - zoom flutter video sdk
  - flutter video session
  - flutter_zoom_videosdk
  - zoom custom video flutter
  - flutter live transcription zoom
---

# Zoom Video SDK (Flutter)

Use this skill for Flutter apps that build custom real-time video session experiences with Zoom Video SDK.

## Quick Links

1. **[Lifecycle Workflow](concepts/lifecycle-workflow.md)** - init -> `joinSession` -> media/control -> leave -> cleanup
2. **[SDK Architecture Pattern](concepts/sdk-architecture-pattern.md)** - helper-based API surface and event model
3. **[High-Level Scenarios](concepts/high-level-scenarios.md)** - common product patterns
4. **[Setup Guide](examples/setup-guide.md)** - package setup and platform prerequisites
5. **[Session Join Pattern](examples/session-join-pattern.md)** - tokenized session join flow
6. **[Event Handling Pattern](examples/event-handling-pattern.md)** - listener mapping and action routing
7. **[SKILL.md](SKILL.md)** - this file, including the full documentation index
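
The lifecycle order in item 1 can be modeled as a small state machine that rejects out-of-order calls. This is a minimal, language-neutral sketch in Python, not `flutter_zoom_videosdk` code. `Stage`, `SessionLifecycle`, and the `media_control` step name are hypothetical.

```python
from enum import Enum, auto


class Stage(Enum):
    """Hypothetical app-side view of where the session lifecycle stands."""
    NEW = auto()
    INITIALIZED = auto()
    IN_SESSION = auto()
    LEFT = auto()
    CLEANED_UP = auto()


# step -> (stages the step may start from, stage after the step)
TRANSITIONS = {
    "init": ({Stage.NEW}, Stage.INITIALIZED),
    "joinSession": ({Stage.INITIALIZED}, Stage.IN_SESSION),
    # Hypothetical stand-in for any audio, video, or control call.
    "media_control": ({Stage.IN_SESSION}, Stage.IN_SESSION),
    "leave": ({Stage.IN_SESSION}, Stage.LEFT),
    "cleanup": ({Stage.LEFT}, Stage.CLEANED_UP),
}


class SessionLifecycle:
    """Hypothetical guard to consult before each SDK call."""

    def __init__(self) -> None:
        self.stage = Stage.NEW

    def advance(self, step: str) -> Stage:
        allowed_from, target = TRANSITIONS[step]
        if self.stage not in allowed_from:
            # Leave the stage unchanged and report the ordering bug.
            raise RuntimeError(f"cannot {step} while {self.stage.name}")
        self.stage = target
        return self.stage


lifecycle = SessionLifecycle()
for step in ("init", "joinSession", "media_control", "leave", "cleanup"):
    lifecycle.advance(step)
```

In a real app, advance to the in-session stage when the SDK reports a successful join, not when the join call is issued.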

## Core Notes

- Video SDK sessions are custom sessions, not Zoom Meetings.
- Keep SDK credentials server-side; generate the session JWT on your backend.
- Integration is event-driven; register listeners before joining a session so early events are not missed.
- Feature support and enum names can differ across Flutter wrapper and native SDK versions.
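
Server-side token generation might look like the minimal sketch below, which signs an HS256 JWT using only the Python standard library so the SDK secret never ships in the app. The `make_session_jwt` helper is hypothetical. The claim names (`app_key`, `tpc`, `role_type`, `version`), the role values, and the two-hour lifetime are assumptions to verify against the current Zoom Video SDK authorization docs.

```python
import base64
import hashlib
import hmac
import json
import time
from typing import Optional


def _b64url(raw: bytes) -> str:
    # JWT segments use URL-safe base64 with the padding removed.
    return base64.urlsafe_b64encode(raw).rstrip(b"=").decode("ascii")


def make_session_jwt(
    sdk_key: str,
    sdk_secret: str,
    session_name: str,
    role_type: int = 0,  # Assumption: 0 = participant, 1 = host.
    ttl_seconds: int = 2 * 60 * 60,  # Assumption: two-hour lifetime.
    now: Optional[int] = None,
) -> str:
    """Hypothetical backend helper that returns a signed session token."""
    issued_at = int(time.time()) if now is None else now
    header = {"alg": "HS256", "typ": "JWT"}
    # Assumption: claim names other than iat/exp; check the official docs.
    payload = {
        "app_key": sdk_key,
        "tpc": session_name,
        "role_type": role_type,
        "version": 1,
        "iat": issued_at,
        "exp": issued_at + ttl_seconds,
    }
    signing_input = ".".join(
        _b64url(json.dumps(part, separators=(",", ":")).encode("utf-8"))
        for part in (header, payload)
    )
    # HMAC-SHA256 over "header.payload", keyed with the SDK secret.
    signature = hmac.new(
        sdk_secret.encode("utf-8"), signing_input.encode("ascii"), hashlib.sha256
    ).digest()
    return f"{signing_input}.{_b64url(signature)}"


# Placeholder credentials; load real values from server configuration.
token = make_session_jwt("demo-key", "demo-secret", "demo-session", now=1_700_000_000)
```

The backend should authenticate the caller and choose the role itself, then return only the token to the Flutter client.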
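
One way to handle both early listener binding and name drift is a thin router between SDK events and app logic. This is a language-neutral sketch in Python, not the wrapper's listener API. `EventRouter` and every event name in it are hypothetical; substitute the names your installed version emits.

```python
from collections import defaultdict
from typing import Any, Callable, DefaultDict, Dict, List

Handler = Callable[[Dict[str, Any]], None]


class EventRouter:
    """Hypothetical router from raw SDK event names to app handlers."""

    def __init__(self, aliases: Dict[str, str]) -> None:
        self._aliases = aliases  # version-specific name -> app-level name
        self._handlers: DefaultDict[str, List[Handler]] = defaultdict(list)
        self.unhandled: List[str] = []

    def on(self, name: str, handler: Handler) -> None:
        self._handlers[name].append(handler)

    def dispatch(self, raw_name: str, payload: Dict[str, Any]) -> bool:
        name = self._aliases.get(raw_name, raw_name)
        handlers = self._handlers.get(name)
        if not handlers:
            # Record the raw name so version drift is visible, not silent.
            self.unhandled.append(raw_name)
            return False
        for handler in handlers:
            handler(payload)
        return True


# Hypothetical names: two SDK versions spelling the same event differently.
router = EventRouter({"join_v1": "session_joined", "join_v2": "session_joined"})
joined: List[str] = []

# Register handlers first; the join call would come after this line.
router.on("session_joined", lambda event: joined.append(event["session"]))

router.dispatch("join_v1", {"session": "a"})
router.dispatch("join_v2", {"session": "b"})
router.dispatch("renamed_event", {})
```

With the alias table in one place, an SDK upgrade that renames an event should only require a change to that map.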

## References

- [Flutter Reference Index](references/flutter-reference.md)
- [Module Map](references/module-map.md)
- [Official Sources](references/official-sources.md)
- [Deprecated and Contradictions](troubleshooting/deprecated-and-contradictions.md)

## Related Skills

- [zoom-video-sdk](../SKILL.md)
- [zoom-oauth](../../oauth/SKILL.md)
- [zoom-general](../../general/SKILL.md)


# Zoom Video SDK Flutter - Documentation Index

## Start Here

1. [SKILL.md](SKILL.md) - this file
2. [Lifecycle Workflow](concepts/lifecycle-workflow.md)
3. [SDK Architecture Pattern](concepts/sdk-architecture-pattern.md)
4. [Setup Guide](examples/setup-guide.md)

## Concepts

- [Lifecycle Workflow](concepts/lifecycle-workflow.md)
- [SDK Architecture Pattern](concepts/sdk-architecture-pattern.md)
- [High-Level Scenarios](concepts/high-level-scenarios.md)

## Examples

- [Setup Guide](examples/setup-guide.md)
- [Session Join Pattern](examples/session-join-pattern.md)
- [Event Handling Pattern](examples/event-handling-pattern.md)

## Troubleshooting

- [Common Issues](troubleshooting/common-issues.md)
- [Version Drift](troubleshooting/version-drift.md)
- [Deprecated and Contradictions](troubleshooting/deprecated-and-contradictions.md)

## Operations

- [RUNBOOK.md](RUNBOOK.md) - 5-minute preflight and debugging checklist.
