# High-Level Scenarios

## 1. Custom mobile collaboration room

- Teams join named sessions through a branded Flutter UI.
- The app uses chat, the command channel, and share helpers for collaboration.
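
Collaboration over the command channel needs an app-defined message format. This is a minimal, SDK-agnostic sketch in Python, assuming the channel carries plain strings. The envelope fields (`v`, `type`, `payload`) and the helper names are hypothetical, not part of the SDK, and a Flutter client would port the same logic to Dart.

```python
import json
from typing import Any, Callable, Dict

# Assumption: this envelope is app-defined and hypothetical, not an SDK format.
ENVELOPE_VERSION = 1


def encode_command(kind: str, payload: Dict[str, Any]) -> str:
    """Serialize an app command into a compact JSON string."""
    message = {"v": ENVELOPE_VERSION, "type": kind, "payload": payload}
    return json.dumps(message, separators=(",", ":"))


def dispatch_command(raw: str, handlers: Dict[str, Callable[[Any], None]]) -> bool:
    """Route a received string to its handler; return False if it was ignored."""
    try:
        message = json.loads(raw)
    except json.JSONDecodeError:
        return False  # Malformed input from a peer is dropped.
    if not isinstance(message, dict) or message.get("v") != ENVELOPE_VERSION:
        return False  # Unknown envelope versions are dropped.
    kind = message.get("type")
    if not isinstance(kind, str) or kind not in handlers:
        return False  # Unknown command types are dropped.
    handlers[kind](message.get("payload"))
    return True
```

Ignoring unknown versions and types lets older and newer app builds share a session without failing on each other's messages.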

## 2. Telehealth or support session app

- The backend issues a session token per appointment.
- The app controls audio and video through strict permission and consent flows.

## 3. Live class / cohort experience

- An instructor hosts the session and manages participants.
- Transcription and cloud recording controls are optional.
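
One way to model the instructor and participant split is a small policy function that decides which controls the UI shows. This is a minimal sketch in which the role names, control names, and feature flags are hypothetical app-level choices, not SDK identifiers.

```python
from typing import Set

# Assumption: all role and control names here are hypothetical app-level labels.
BASE_CONTROLS = {"toggle_audio", "toggle_video", "chat"}
INSTRUCTOR_CONTROLS = {"mute_participant", "remove_participant"}


def visible_controls(
    role: str, transcription_enabled: bool = False, recording_enabled: bool = False
) -> Set[str]:
    """Return the controls to render for a role and class configuration."""
    controls = set(BASE_CONTROLS)  # Copy so the shared constant is not mutated.
    if role != "instructor":
        return controls
    controls |= INSTRUCTOR_CONTROLS
    # Optional features appear only when the class has opted in.
    if transcription_enabled:
        controls.add("toggle_transcription")
    if recording_enabled:
        controls.add("toggle_cloud_recording")
    return controls
```

Hiding a control only shapes the UI; it does not replace enforcing host privileges for the session itself.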

## 4. Event companion app

- A lightweight mobile client accompanies live events.
- The app uses live stream status, session status, and quality telemetry to adapt the UX.
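
UX adaptation can be sketched as a small state machine driven by status and quality samples. This example assumes a hypothetical 0 to 5 quality score, and the thresholds, mode names, and class name are also assumptions. It adds hysteresis (downgrade immediately, recover slowly) as one possible technique.

```python
class UxAdapter:
    """Hypothetical helper: pick a UI mode from status and quality samples."""

    POOR_MAX = 1  # Assumption: scores at or below this are poor.
    GOOD_MIN = 3  # Assumption: scores at or above this are good.

    def __init__(self, recover_after: int = 3) -> None:
        self.mode = "waiting"
        self._recover_after = recover_after
        self._good_streak = 0

    def update(self, is_live: bool, quality: int) -> str:
        if not is_live:
            self.mode, self._good_streak = "waiting", 0
        elif quality <= self.POOR_MAX:
            # Downgrade on the first poor sample.
            self.mode, self._good_streak = "audio_only", 0
        elif self.mode == "audio_only":
            # Recover only after several consecutive good samples.
            is_good = quality >= self.GOOD_MIN
            self._good_streak = self._good_streak + 1 if is_good else 0
            if self._good_streak >= self._recover_after:
                self.mode, self._good_streak = "video", 0
        else:
            self.mode = "video"
        return self.mode
```

Requiring a streak of good samples keeps the UI from flipping between modes on an unstable mobile network.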
