# Lifecycle Workflow

Recommended execution flow for Flutter Video SDK integrations:

1. Initialize the SDK with `InitConfig`.
2. Register event listener(s) and app state handlers before joining, so early session events are not missed.
3. Join the session with a signed token.
4. Start audio/video/share flows through the SDK helpers.
5. Handle participant/session events and quality telemetry.
6. Leave the session, then run cleanup.
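
The steps above can be sketched with nested `try`/`finally` blocks, so that leave and cleanup still run when an earlier step fails. This is a minimal model in Python, not the Flutter SDK API: `FakeVideoSdk`, its method names and signatures, `run_session`, and the config and token values are hypothetical stand-ins.

```python
import asyncio


class FakeVideoSdk:
    """Hypothetical stand-in for the SDK; it only records the call order."""

    def __init__(self, fail_join=False):
        self.calls = []
        self.fail_join = fail_join  # Assumption: lets us simulate a rejected join.

    async def init_sdk(self, config):
        self.calls.append("initSdk")

    def add_listener(self, listener):
        self.calls.append("addListener")

    async def join_session(self, token):
        self.calls.append("joinSession")
        if self.fail_join:
            raise RuntimeError("join failed")

    async def leave_session(self):
        self.calls.append("leaveSession")

    async def cleanup(self):
        self.calls.append("cleanup")


async def run_session(sdk, config, listener, token, in_session):
    """Hypothetical driver that runs steps 1 to 6 in order."""
    await sdk.init_sdk(config)  # Step 1
    try:
        sdk.add_listener(listener)  # Step 2: before joining
        await sdk.join_session(token)  # Step 3
        try:
            await in_session(sdk)  # Steps 4 and 5: media flows and events
        finally:
            await sdk.leave_session()  # Step 6: reached only if the join succeeded
    finally:
        await sdk.cleanup()  # Step 6: runs whenever init succeeded


async def start_media(sdk):
    """Hypothetical in-session work standing in for the helper calls."""
    sdk.calls.append("startMedia")


demo_sdk = FakeVideoSdk()
asyncio.run(run_session(demo_sdk, {}, print, "signed-token", start_media))
```

The inner `finally` pairs leave with join, and the outer one pairs cleanup with init. Dart has the same `async`/`await` and `try`/`finally` constructs, so the shape should carry over.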

## Sequence Diagram

```text
Flutter App
  -> initSdk(initConfig)
  -> register ZoomVideoSdkEventListener
  -> joinSession(joinConfig)
  -> use audio/video/share/chat helpers
  -> handle EventType callbacks
  -> leaveSession
  -> cleanup
```
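
One way to enforce this sequence in app code is a small state machine that rejects out-of-order calls, such as using a helper before `joinSession`. This is a minimal sketch in Python: `Phase`, `LifecycleGuard`, the action names `registerListener`, `useHelper`, and `handleEvent`, and the early-cleanup transitions are assumptions for illustration, not part of the SDK.

```python
from enum import Enum, auto


class Phase(Enum):
    """Hypothetical app-side phases, one per stage of the sequence."""

    IDLE = auto()
    INITIALIZED = auto()
    LISTENING = auto()
    IN_SESSION = auto()
    LEFT = auto()
    CLEANED_UP = auto()


# Maps (current phase, action) to the next phase; any other pair is rejected.
TRANSITIONS = {
    (Phase.IDLE, "initSdk"): Phase.INITIALIZED,
    (Phase.INITIALIZED, "registerListener"): Phase.LISTENING,
    (Phase.LISTENING, "joinSession"): Phase.IN_SESSION,
    (Phase.IN_SESSION, "useHelper"): Phase.IN_SESSION,
    (Phase.IN_SESSION, "handleEvent"): Phase.IN_SESSION,
    (Phase.IN_SESSION, "leaveSession"): Phase.LEFT,
    (Phase.LEFT, "cleanup"): Phase.CLEANED_UP,
    # Assumption: cleanup is also allowed when the app never joined.
    (Phase.INITIALIZED, "cleanup"): Phase.CLEANED_UP,
    (Phase.LISTENING, "cleanup"): Phase.CLEANED_UP,
}


class LifecycleGuard:
    """Hypothetical guard that tracks the phase and validates each action."""

    def __init__(self):
        self.phase = Phase.IDLE

    def advance(self, action):
        next_phase = TRANSITIONS.get((self.phase, action))
        if next_phase is None:
            # The phase is left unchanged when the action is rejected.
            raise RuntimeError(f"{action} is not allowed in phase {self.phase.name}")
        self.phase = next_phase
        return next_phase


# Walk the sequence from the diagram.
guard = LifecycleGuard()
for action in ("initSdk", "registerListener", "joinSession",
               "useHelper", "handleEvent", "leaveSession", "cleanup"):
    guard.advance(action)
```

Helper calls and event handling loop back to `IN_SESSION`, so they can repeat and interleave freely between join and leave.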
