# SDK Architecture Pattern

The Flutter wrapper organizes its API around per-domain helper objects and exposes constants that identify SDK events.

## Layers

- Core platform wrapper (`ZoomVideoSdk`, platform channel).
- Session object and user/session state models.
- Domain helpers: audio, video, chat, share, recording, live transcription, phone, subsession.
- Event channel via `ZoomVideoSdkEventListener` and `EventType` constants.
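
The layers above can be pictured with a minimal sketch, written in TypeScript rather than Dart. Every class, method, and event name in it is a hypothetical stand-in, not the real SDK API: `SdkFacade` loosely plays the role of `ZoomVideoSdk`, and `EventBus` loosely plays the role of `ZoomVideoSdkEventListener`.

```typescript
// Hypothetical stand-ins only; none of these names come from the SDK.
type SdkEvent = { type: string; userId: string };
type SdkListener = (event: SdkEvent) => void;

// Event layer: fans each event out to the registered listeners.
class EventBus {
  private listeners: SdkListener[] = [];
  addListener(listener: SdkListener): void {
    this.listeners.push(listener);
  }
  emit(event: SdkEvent): void {
    this.listeners.forEach((listener) => listener(event));
  }
}

// Core layer: a fake platform channel that records calls and echoes an event.
class FakePlatformChannel {
  readonly calls: string[] = [];
  readonly events = new EventBus();
  invoke(method: string, userId: string): void {
    this.calls.push(method);
    this.events.emit({ type: `${method}.done`, userId });
  }
}

// Domain helper layer: one small class per feature area.
class AudioHelper {
  private channel: FakePlatformChannel;
  constructor(channel: FakePlatformChannel) {
    this.channel = channel;
  }
  mute(userId: string): void {
    this.channel.invoke("audio.mute", userId);
  }
}

// Entry point: owns the channel, the session state, and the helpers.
class SdkFacade {
  readonly channel = new FakePlatformChannel();
  readonly session = { myUserId: "user-1" }; // assumed session state shape
  readonly audio = new AudioHelper(this.channel);
}

const sdk = new SdkFacade();
const received: SdkEvent[] = [];
sdk.channel.events.addListener((event) => {
  received.push(event);
});
sdk.audio.mute(sdk.session.myUserId);
```

In this sketch, calls flow down through a helper to the channel, while results flow back up through the event layer.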

## Pattern

1. Resolve the helper or session object for the feature.
2. Invoke its async method.
3. Handle the resulting event callback and apply any state transitions.
4. Update the UI or store from the event payload.
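
The four steps can be sketched as follows, in TypeScript rather than Dart. `FakeSdk`, `getAudioHelper`, `mute`, `deliverEvents`, and the `audioStatusChanged` event are hypothetical names, and the sketch assumes the event arrives some time after the async call resolves.

```typescript
// Hypothetical types and methods; the real SDK names and payloads may differ.
type AudioEvent = { type: "audioStatusChanged"; userId: string; muted: boolean };
type AudioListener = (event: AudioEvent) => void;

class FakeSdk {
  private listeners: AudioListener[] = [];
  private pending: AudioEvent[] = [];

  addListener(listener: AudioListener): void {
    this.listeners.push(listener);
  }

  getAudioHelper() {
    return {
      // Queues the event instead of firing it, to mimic delayed delivery.
      mute: async (userId: string): Promise<void> => {
        this.pending.push({ type: "audioStatusChanged", userId, muted: true });
      },
    };
  }

  // Simulates the native side delivering all queued events.
  deliverEvents(): void {
    const batch = this.pending.splice(0);
    batch.forEach((event) => this.listeners.forEach((l) => l(event)));
  }
}

async function runPattern(userId: string) {
  const fakeSdk = new FakeSdk();
  const mutedByUser = new Map<string, boolean>(); // stands in for the store

  // Steps 3 and 4: handle the callback and update the store from its payload.
  fakeSdk.addListener((event) => {
    mutedByUser.set(event.userId, event.muted);
  });

  const audio = fakeSdk.getAudioHelper(); // step 1: resolve the helper
  await audio.mute(userId); // step 2: invoke the async method

  const afterCall = mutedByUser.get(userId); // no event delivered yet
  fakeSdk.deliverEvents();
  const afterEvent = mutedByUser.get(userId); // set by the listener
  return { afterCall, afterEvent };
}
```

The listener is registered before the call so the event cannot be missed, and the store changes only when the event is handled, not when the call returns.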

## Design guidance

- Keep event-to-state mapping in one place.
- Treat SDK enums and error codes as versioned contracts that can change between releases.
- Wrap helper calls in adapter methods so an SDK upgrade touches the adapters rather than every call site.
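
One way to apply all three guidelines is sketched here in TypeScript rather than Dart, using a reducer function for the centralized mapping. The event types, result codes, and `ChatHelperLike.send` method are assumptions for illustration, not values taken from the SDK.

```typescript
// Hypothetical event, state, and result-code names; not the real SDK values.
type RosterEvent = { type: string; userId: string };
type AppState = { users: string[] };
type AppResult = "ok" | "permissionDenied" | "unknown";

// Centralized mapping: the only place where events turn into state.
function reduceEvent(state: AppState, event: RosterEvent): AppState {
  switch (event.type) {
    case "userJoined":
      return { users: [...state.users, event.userId] };
    case "userLeft":
      return { users: state.users.filter((id) => id !== event.userId) };
    default:
      return state; // unrecognized event types leave state unchanged
  }
}

// Versioned contract: review this table whenever the SDK version changes.
const RESULT_CODES = new Map<string, AppResult>([
  ["Success", "ok"],
  ["NoPermission", "permissionDenied"],
]);

function toAppResult(code: string): AppResult {
  return RESULT_CODES.get(code) ?? "unknown"; // fallback for unmapped codes
}

// Assumed shape of the underlying helper.
interface ChatHelperLike {
  send(message: string): Promise<string>;
}

// Adapter: app code calls this class and never sees raw SDK codes.
class ChatAdapter {
  private helper: ChatHelperLike;
  constructor(helper: ChatHelperLike) {
    this.helper = helper;
  }
  async sendMessage(message: string): Promise<AppResult> {
    return toAppResult(await this.helper.send(message));
  }
}
```

With this layout, a renamed helper method or a new error code would be absorbed in `ChatAdapter` and `RESULT_CODES`, and the `"unknown"` fallback keeps unmapped codes from being mistaken for success.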
