# Event Handling Pattern

Bind the SDK event listener early, and route every event through a single reducer or state manager so UI state has one source of truth.

## Pattern

1. Register the listener before joining the session (or immediately after) so early events are not missed.
2. Map each `EventType` value you care about to a handler.
3. Keep handler side effects minimal and predictable.
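
The three steps above can be sketched as a small SDK-independent model in TypeScript; the same shape should carry over to Dart. `FakeSdk`, `reduce`, the payload fields, and the `onSessionJoin` / `onSessionLeave` names are assumptions for illustration, so check them against the SDK's actual `EventType` values and listener API.

```typescript
// Hypothetical event shapes; real SDK payloads will differ.
type SdkEvent =
  | { type: "onSessionJoin" } // assumed name
  | { type: "onSessionLeave" } // assumed name
  | { type: "onUserVideoStatusChanged"; userId: string; videoOn: boolean };

interface SessionState {
  joined: boolean;
  videoOn: Record<string, boolean>;
}

// Steps 2 and 3: one pure function maps each event type to a state change.
function reduce(state: SessionState, ev: SdkEvent): SessionState {
  switch (ev.type) {
    case "onSessionJoin":
      return { ...state, joined: true };
    case "onSessionLeave":
      return { joined: false, videoOn: {} };
    case "onUserVideoStatusChanged":
      return { ...state, videoOn: { ...state.videoOn, [ev.userId]: ev.videoOn } };
  }
}

// Hypothetical stand-in for the SDK; not the real API.
class FakeSdk {
  private listeners: Array<(ev: SdkEvent) => void> = [];

  addListener(fn: (ev: SdkEvent) => void): void {
    this.listeners.push(fn);
  }

  emit(ev: SdkEvent): void {
    this.listeners.forEach((fn) => fn(ev));
  }

  // Emits the join event right away, so a listener added later would miss it.
  join(): void {
    this.emit({ type: "onSessionJoin" });
  }
}

let sessionState: SessionState = { joined: false, videoOn: {} };
const sdk = new FakeSdk();

// Step 1: register the listener before joining.
sdk.addListener((ev) => {
  sessionState = reduce(sessionState, ev);
});
sdk.join();
sdk.emit({ type: "onUserVideoStatusChanged", userId: "alice", videoOn: true });
```

Because `reduce` has no side effects, it can be unit-tested by replaying a list of events without a live session.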

## Typical events to prioritize

- session join/leave
- user join/leave and user video/audio status changes
- share status changes
- error and subscribe-failure events
- chat and command channel events
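
One way to make sure none of these groups is forgotten is an exhaustive handler table with a fallback for unmapped events. This is a minimal sketch: the four `onUser...` names appear in this document, while the `placeholder...` names, the group labels, and `dispatch` are hypothetical and should be replaced with the SDK's real `EventType` values.

```typescript
// Hypothetical group labels mirroring the priority list.
type EventGroup = "session" | "user" | "share" | "error" | "messaging";

const groupOf: { [eventName: string]: EventGroup | undefined } = {
  onUserJoin: "user",
  onUserLeave: "user",
  onUserVideoStatusChanged: "user",
  onUserAudioStatusChanged: "user",
  // Placeholder names (assumptions); substitute the real EventType values.
  placeholderSessionJoin: "session",
  placeholderSessionLeave: "session",
  placeholderShareStatus: "share",
  placeholderError: "error",
  placeholderSubscribeFail: "error",
  placeholderChatMessage: "messaging",
  placeholderCommand: "messaging",
};

const trace: string[] = [];

// Record<EventGroup, ...> makes a missing group a compile-time error.
const handlers: Record<EventGroup, (eventName: string) => void> = {
  session: (e) => trace.push(`session:${e}`),
  user: (e) => trace.push(`user:${e}`),
  share: (e) => trace.push(`share:${e}`),
  error: (e) => trace.push(`error:${e}`),
  messaging: (e) => trace.push(`messaging:${e}`),
};

// Returns false for unmapped events and records them instead of dropping them.
function dispatch(eventName: string): boolean {
  const group = groupOf[eventName];
  if (group === undefined) {
    trace.push(`unhandled:${eventName}`);
    return false;
  }
  handlers[group](eventName);
  return true;
}

dispatch("onUserJoin");
dispatch("placeholderSubscribeFail");
```

Recording unmapped events makes it easier to spot gaps in coverage during testing.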

## Minimum realtime media UX checklist

To validate a session across two devices, include at least these controls and views:

- join/leave session
- local mic mute/unmute
- local video on/off
- camera switch
- speaker toggle
- remote participant video tiles
- event log panel (timestamped)
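
The timestamped event log is the one item on this checklist that needs its own data structure. A minimal sketch follows, assuming a hypothetical `EventLog` class with a fixed capacity so a long session does not grow the log without bound; the capacity value and line format are illustrative choices.

```typescript
interface LogEntry {
  at: Date;
  message: string;
}

// Hypothetical bounded log backing the event log panel.
class EventLog {
  private entries: LogEntry[] = [];
  private capacity: number;
  private now: () => Date;

  // The clock is injectable so tests can use fixed timestamps.
  constructor(capacity: number, now: () => Date = () => new Date()) {
    this.capacity = capacity;
    this.now = now;
  }

  add(message: string): void {
    this.entries.push({ at: this.now(), message });
    // Drop the oldest entry once the capacity is exceeded.
    if (this.entries.length > this.capacity) {
      this.entries.shift();
    }
  }

  // Oldest first, with UTC ISO 8601 timestamps.
  lines(): string[] {
    return this.entries.map((e) => `${e.at.toISOString()} ${e.message}`);
  }
}

const eventLog = new EventLog(200); // 200 is an assumed capacity
eventLog.add("onUserJoin");
eventLog.add("onUserAudioStatusChanged");
```

UTC timestamps make it easier to line up the logs from both devices, provided their clocks are roughly in sync.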

## Remote media rendering pattern

- On session join, fetch the current users and render the local preview and remote tiles.
- On `onUserJoin` and `onUserLeave`, refresh the participant list and re-render.
- On `onUserVideoStatusChanged` and `onUserAudioStatusChanged`, update UI state from the event rather than relying only on optimistic updates, so the UI reflects what the SDK reports.
- Use one code path to refresh the participant list so UI state does not drift from SDK state.
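
These rules can be sketched as a controller with a single refresh path for membership changes and event-driven updates for media status. `ParticipantController`, `fetchUsers`, the payload fields, and the `onSessionJoin` name are assumptions for illustration; the fetch is synchronous here for brevity, while the real SDK call may be asynchronous.

```typescript
// Hypothetical tile model.
interface Participant {
  userId: string;
  videoOn: boolean;
  muted: boolean;
}

// Hypothetical payloads; onSessionJoin is an assumed name.
type MediaEvent =
  | { type: "onSessionJoin" | "onUserJoin" | "onUserLeave" }
  | { type: "onUserVideoStatusChanged"; userId: string; videoOn: boolean }
  | { type: "onUserAudioStatusChanged"; userId: string; muted: boolean };

class ParticipantController {
  tiles: Participant[] = [];
  private fetchUsers: () => Participant[];

  // fetchUsers stands in for the SDK's "current users" query (assumption).
  constructor(fetchUsers: () => Participant[]) {
    this.fetchUsers = fetchUsers;
  }

  // The only place that adds or removes tiles.
  private refresh(): void {
    this.tiles = this.fetchUsers().map((u) => ({ ...u }));
  }

  // Updates one existing tile; unknown user IDs are ignored.
  private patch(userId: string, change: Partial<Participant>): void {
    this.tiles = this.tiles.map((t) => (t.userId === userId ? { ...t, ...change } : t));
  }

  handle(ev: MediaEvent): void {
    switch (ev.type) {
      case "onSessionJoin":
      case "onUserJoin":
      case "onUserLeave":
        this.refresh();
        break;
      case "onUserVideoStatusChanged":
        this.patch(ev.userId, { videoOn: ev.videoOn });
        break;
      case "onUserAudioStatusChanged":
        this.patch(ev.userId, { muted: ev.muted });
        break;
    }
  }
}

// Simulated roster in place of a live session.
const roster: Participant[] = [{ userId: "me", videoOn: true, muted: false }];
const controller = new ParticipantController(() => roster);

controller.handle({ type: "onSessionJoin" });
roster.push({ userId: "bob", videoOn: false, muted: true });
controller.handle({ type: "onUserJoin" });
controller.handle({ type: "onUserVideoStatusChanged", userId: "bob", videoOn: true });
```

In this design a button press would only ask the SDK to change state; the tile changes when the matching status event arrives.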
