# Session Join Pattern

## Flow

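1. Backend signs the Video SDK session token (a JWT) and returns it to the app.
2. App creates a `JoinSessionConfig` with the session name, token, user name, and audio/video options.
3. App calls `joinSession` with that config.
4. UI reacts to session and user event callbacks.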
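
Step 1 runs on the backend rather than in the Flutter app, so the minimal sketch of it here uses Python and only the standard library. The HS256 algorithm, the claim names (`app_key`, `tpc`, `role_type`, `version`, `iat`, `exp`), the role values, and the two-hour lifetime are assumptions to check against the current Video SDK authorization docs. The helpers `sign_session_token` and `_b64url` and their parameters are hypothetical.

```python
import base64
import hashlib
import hmac
import json
import time
from typing import Optional


def _b64url(data: bytes) -> str:
    """Hypothetical helper: base64url-encode without padding, as JWTs require."""
    return base64.urlsafe_b64encode(data).rstrip(b"=").decode("ascii")


def sign_session_token(
    sdk_key: str,
    sdk_secret: str,
    session_name: str,
    role_type: int = 0,  # Assumption: 0 = participant, 1 = host.
    ttl_seconds: int = 7200,  # Assumption: two hours is an accepted lifetime.
    now: Optional[int] = None,  # Overrides the current time, useful in tests.
) -> str:
    """Hypothetical helper: build and sign an HS256 JWT for one session."""
    issued_at = int(time.time()) if now is None else now
    header = {"alg": "HS256", "typ": "JWT"}  # Assumption: HS256 signing.
    # Assumption: claim names and the version value follow the Video SDK JWT format.
    payload = {
        "app_key": sdk_key,
        "tpc": session_name,
        "role_type": role_type,
        "version": 1,
        "iat": issued_at,
        "exp": issued_at + ttl_seconds,
    }
    # The signed input is "<encoded header>.<encoded payload>".
    signing_input = ".".join(
        _b64url(json.dumps(part, separators=(",", ":")).encode("utf-8"))
        for part in (header, payload)
    )
    signature = hmac.new(
        sdk_secret.encode("utf-8"), signing_input.encode("ascii"), hashlib.sha256
    ).digest()
    return f"{signing_input}.{_b64url(signature)}"


# Placeholder credentials; a real backend would load them from secret storage.
token = sign_session_token("<SDK_KEY>", "<SDK_SECRET>", "my-session")
```

Signing on the backend keeps the SDK secret out of the shipped app, which only receives the short-lived token. Assuming `tpc` carries the session name, it should match the `sessionName` the app puts in `JoinSessionConfig`.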

## Minimal shape

```dart
final joinConfig = JoinSessionConfig(
  sessionName: 'my-session',
  token: '<VIDEO_SDK_JWT>',
  userName: 'Mobile User',
  audioOptions: {'connect': true, 'mute': true},
  videoOptions: {'localVideoOn': true},
);
await zoom.joinSession(joinConfig);
```
