# Setup Guide

## 0. Flutter and Android tooling baseline (Windows)

Install Flutter and verify that it runs before wiring in the SDK.

```powershell
# clone the stable channel (example install location)
git clone https://github.com/flutter/flutter.git -b stable --depth 1 C:\users\dreamtcs\tools\flutter

# verify the install and check the Android toolchain
C:\users\dreamtcs\tools\flutter\bin\flutter.bat --version
C:\users\dreamtcs\tools\flutter\bin\flutter.bat doctor -v
```

If `flutter` is not on your shell's `PATH`, use the full `flutter.bat` path for every command.
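
A minimal sketch of that fallback for scripts, assuming a Bash shell (for example Git Bash on Windows). The helper name `resolve_flutter` is hypothetical.

```bash
# Hypothetical helper: print the Flutter command to use.
# Prefers `flutter` on PATH, then falls back to the full path given as $1.
resolve_flutter() {
  if command -v flutter >/dev/null 2>&1; then
    command -v flutter
  elif [ -f "$1" ]; then
    printf '%s\n' "$1"
  else
    echo "flutter not found on PATH or at $1" >&2
    return 1
  fi
}
```

Usage, assuming Git Bash path syntax: `FLUTTER="$(resolve_flutter /c/users/dreamtcs/tools/flutter/bin/flutter.bat)" && "$FLUTTER" --version`.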

## 1. Install package

```yaml
# pubspec.yaml
dependencies:
  flutter_zoom_videosdk: ^<version>
```

```bash
flutter pub get
```
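
A caret constraint allows a range of versions, so it can help to confirm which one was resolved. This sketch reads it from `pubspec.lock`, assuming the usual layout (package names indented two spaces, `version:` indented four). The helper name `locked_version` is hypothetical.

```bash
# Hypothetical helper: print the resolved version of package $1 from lockfile $2.
# Assumption: standard pubspec.lock indentation.
locked_version() {
  awk -v pkg="$1" '
    { sub(/\r$/, "") }                        # tolerate CRLF line endings
    $0 == ("  " pkg ":") { found = 1; next }  # start of the package entry
    found && /^    version:/ { gsub(/"/, "", $2); print $2; exit }
  ' "$2"
}
```

Usage: `locked_version flutter_zoom_videosdk pubspec.lock`.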

## 2. Initialize SDK

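```dart
// Hypothetical wrapper: `await` needs an async function.
Future<void> initZoom() async {
  final zoom = ZoomVideoSdk();
  await zoom.initSdk(InitConfig(
    domain: 'zoom.us',
    enableLog: true, // enable SDK logging for troubleshooting
  ));
}
```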

If initialization fails without a clear error string, wrap the `initSdk` call in a `try` / `on PlatformException catch` block and surface the exception's `code`, `message`, and `details` in your UI logs.
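
When the exception only reaches the device log, the same fields can be pulled out from there. This sketch assumes the log line ends with Flutter's default `PlatformException(code, message, details, stacktrace)` text and that `code`, `details`, and `stacktrace` contain no commas. The helper name `split_platform_errors` is hypothetical.

```bash
# Hypothetical filter: reads log lines on stdin, prints one line per match.
# Assumption: only the message field may contain commas.
split_platform_errors() {
  tr -d '\r' |
    sed -n 's/.*PlatformException(\([^,]*\), \(.*\), \([^,]*\), [^,]*)$/code=\1 message=\2 details=\3/p'
}
```

Usage: `adb logcat -d | split_platform_errors`.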

## 3. Core prerequisites

- A Flutter and Dart toolchain compatible with your `flutter_zoom_videosdk` version.
- Native iOS and Android projects configured to meet the package's requirements.
- A backend service that generates Video SDK JWTs.
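
As a rough picture of what the backend produces, this sketch signs an HS256 JWT with `openssl`. The claim names (`app_key`, `tpc`, `role_type`, `version`, `iat`, `exp`) and the 1800-second default lifetime are assumptions to check against Zoom's current auth docs. The helper names are hypothetical.

```bash
# Hypothetical helper: base64url-encode stdin without padding, as JWT requires.
b64url() { openssl base64 -A | tr '+/' '-_' | tr -d '='; }

# Hypothetical helper: make_token <sdk-key> <sdk-secret> <session> <role> [ttl-seconds]
# Assumption: claim names and default TTL; inputs are not JSON-escaped.
make_token() {
  iat=$(date +%s)
  exp=$((iat + ${5:-1800}))
  header=$(printf '{"alg":"HS256","typ":"JWT"}' | b64url)
  payload=$(printf '{"app_key":"%s","tpc":"%s","role_type":%d,"version":1,"iat":%d,"exp":%d}' \
    "$1" "$3" "$4" "$iat" "$exp" | b64url)
  # The signature is HMAC-SHA256 over "header.payload", keyed by the SDK secret.
  sig=$(printf '%s.%s' "$header" "$payload" |
    openssl dgst -sha256 -hmac "$2" -binary | b64url)
  printf '%s.%s.%s\n' "$header" "$payload" "$sig"
}
```

This is only suitable for local testing on a trusted machine, since the secret appears in the process arguments. A real backend would use a JWT library.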

## 4. Android host app requirements

- Set `minSdk` to at least `28` in the app module.
- Declare the camera and microphone permissions in the manifest and request them at runtime (plus Bluetooth connect where applicable).
- If Java compilation fails with `ZoomVideoSDKDelegate not found`, add the Zoom Android artifacts to the app module's dependencies:

```kotlin
// app module build file (Gradle Kotlin DSL)
dependencies {
  implementation("us.zoom.videosdk:zoomvideosdk-core:2.3.10")
  implementation("us.zoom.videosdk:zoomvideosdk-videoeffects:2.3.10")
  implementation("us.zoom.videosdk:zoomvideosdk-annotation:2.3.10")
  implementation("us.zoom.videosdk:zoomvideosdk-whiteboard:2.3.10")
  implementation("us.zoom.videosdk:zoomvideosdk-broadcast-streaming:2.3.10")
}
```
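
The `minSdk` and permission requirements can be spot-checked with a sketch like this one. It assumes the standard Flutter layout (`android/app`) and a literal `minSdk` number in the Gradle file. It checks manifest declarations only, not runtime requests. The helper name `check_android_host` is hypothetical.

```bash
# Hypothetical helper: check_android_host <app-module-dir>
# Returns 1 if minSdk or a required permission is missing.
check_android_host() {
  manifest="$1/src/main/AndroidManifest.xml"
  rc=0
  # Matches `minSdk = 28` (Kotlin DSL) and `minSdkVersion 28` (Groovy).
  min=$(cat "$1"/build.gradle* |
    sed -n 's/^[[:space:]]*minSdk\(Version\)\{0,1\}[[:space:]=]*\([0-9][0-9]*\).*/\2/p' |
    head -n 1)
  if [ -z "$min" ] || [ "$min" -lt 28 ]; then
    echo "minSdk must be a literal value >= 28 (found: ${min:-none})"
    rc=1
  fi
  for perm in CAMERA RECORD_AUDIO; do
    if ! grep -qF "android.permission.$perm\"" "$manifest"; then
      echo "missing permission: $perm"
      rc=1
    fi
  done
  # Bluetooth connect is only needed in some apps, so warn without failing.
  grep -qF 'android.permission.BLUETOOTH_CONNECT"' "$manifest" ||
    echo "note: BLUETOOTH_CONNECT not declared"
  return "$rc"
}
```

Usage, from the project root: `check_android_host android/app`.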

## 5. ADB device setup (physical Android device recommended)

If the emulator starts unreliably, run on a real phone over wireless debugging:

```bash
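# pair (port and code come from the phone's Wireless debugging screen)
adb pair <ip:pair-port> <pair-code>

# connect (use the mDNS connect port, which differs from the pairing port)
adb connect <ip:connect-port>

# confirm the phone is listed and note its device ID
adb devices -l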
```

Then run the app, using the device ID listed by `adb devices -l`:

```bash
flutter run -d <device-id> --debug --no-resident
```
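
To avoid copying the ID by hand, a small sketch can pick the first ready device. It assumes `adb devices -l` prints the serial in the first column and the state in the second. The helper name `first_device` is hypothetical.

```bash
# Hypothetical filter: reads `adb devices -l` output on stdin.
# Prints the first serial whose state is "device" (skips offline/unauthorized)
# and exits non-zero when none is ready.
first_device() {
  tr -d '\r' | awk '$2 == "device" && !n++ { print $1 } END { exit !n }'
}
```

Usage: `id=$(adb devices -l | first_device) && flutter run -d "$id" --debug --no-resident`.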

## 6. Security baseline

- Never embed the SDK secret in the app bundle.
- Issue short-lived session tokens from the server.
- Validate all session join parameters before calling the SDK.
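
The secret and validation rules can be sketched as two checks. Both helper names are hypothetical. The token check tests JWT shape only, not the signature.

```bash
# Hypothetical helper: contains_secret <dir> <secret>
# Succeeds if the literal secret appears in any file under <dir>.
contains_secret() {
  grep -rqF -- "$2" "$1"
}

# Hypothetical helper: valid_join_params <session> <token> <user-name>
valid_join_params() {
  if [ -z "$1" ] || [ -z "$3" ]; then
    return 1
  fi
  # A JWT is three base64url segments separated by dots.
  printf '%s\n' "$2" | grep -Eq '^[A-Za-z0-9_-]+\.[A-Za-z0-9_-]+\.[A-Za-z0-9_-]+$'
}
```

`contains_secret` could run in CI against `lib/` and `android/`. The app itself should apply the same join checks in Dart before calling the SDK.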
