# Flutter Reference Index

Primary sources used:

- `raw-docs/developers.zoom.us/docs/video-sdk/flutter/*.md`
- `raw-docs/marketplacefront.zoom.us/sdk/video-sdk/flutter/index.md`
- `raw-docs/marketplacefront.zoom.us/sdk/video-sdk/flutter/...` (crawled API reference set)
- Local analysis of the package archive (Flutter Video SDK zip)

API reference base URL:

- https://marketplacefront.zoom.us/sdk/custom/flutter/index.html
