# Module Map

## Core

- `native_zoom_videosdk` (initialization, session join, session leave)
- `native_zoom_videosdk_event_listener` (`EventType` constants)
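
A minimal sketch of how these two modules might fit together, with calls running in the order init, register listeners, join, leave and state changes reported through named event constants. It uses TypeScript for illustration only (a Flutter app would use Dart). `SessionSketch`, `SketchEventType`, and every method and event name are hypothetical stand-ins, not SDK APIs.

```typescript
// Hypothetical stand-in for event constants; the real names are in `EventType`.
const SketchEventType = {
  joined: "joined",
  left: "left",
} as const;
type SketchEvent = (typeof SketchEventType)[keyof typeof SketchEventType];

// Hypothetical stand-in for the core module; not the SDK's API.
class SessionSketch {
  private handlers: Record<SketchEvent, Array<() => void>> = { joined: [], left: [] };

  // Registers a handler and returns a function that unregisters it.
  on(event: SketchEvent, handler: () => void): () => void {
    this.handlers[event].push(handler);
    return () => {
      this.handlers[event] = this.handlers[event].filter((h) => h !== handler);
    };
  }

  init(): void {}

  join(): void {
    this.emit(SketchEventType.joined);
  }

  leave(): void {
    this.emit(SketchEventType.left);
  }

  private emit(event: SketchEvent): void {
    this.handlers[event].forEach((h) => h());
  }
}

// Handlers are registered after init and before join so the first event is observed.
const seen: string[] = [];
const session = new SessionSketch();
session.init();
session.on(SketchEventType.joined, () => seen.push("joined"));
session.on(SketchEventType.left, () => seen.push("left"));
session.join();
session.leave();
console.log(seen.join(",")); // prints "joined,left"
```

Subscribing through constants rather than raw strings turns a mistyped event name into a compile-time error.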

## Media and session helpers

- audio/video/share helpers
- chat helper and command channel
- user/session helpers
- recording/live stream/live transcription helpers
- subsession, whiteboard, virtual background, phone/CRC helpers

## Models / enums

- status enums (recording, live stream, network, device)
- error enums and failure reasons
- session quality/statistics objects
