# Official Sources

Primary sources used for this skill:

- Zoom Video SDK for Flutter docs: https://developers.zoom.us/docs/video-sdk/flutter/
- Zoom Flutter API reference: https://marketplacefront.zoom.us/sdk/custom/flutter/index.html
- Zoom Flutter quickstart repo: https://github.com/zoom/videosdk-flutter-quickstart
- Analysis of a local copy of the Flutter Video SDK package archive (zip)

Crawled snapshots of the Zoom documentation sites:

- `skills/raw-docs/developers.zoom.us/docs/video-sdk/flutter/`
- `skills/raw-docs/marketplacefront.zoom.us/sdk/video-sdk/flutter/`
