# Common Issues

## Join fails or stalls

- Validate how the JWT is generated and confirm it has not expired.
- Ensure `sessionName` and the other join config fields are present and valid.
- Verify SDK initialization completed before calling `joinSession`.
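
The token check can be scripted outside the app. This is a minimal Python sketch, assuming the token carries a standard `exp` claim (seconds since the epoch) and stores the session name in a `tpc` claim; confirm the claim names against your token generator. The helper names are hypothetical, and the signature is not verified.

```python
import base64
import json
import time
from typing import List, Optional


def decode_jwt_payload(token: str) -> dict:
    """Hypothetical helper: decode the JWT payload WITHOUT verifying the signature."""
    parts = token.split(".")
    if len(parts) != 3:
        raise ValueError("expected a header.payload.signature token")
    # JWT segments are unpadded base64url, so restore the padding first.
    payload = parts[1] + "=" * (-len(parts[1]) % 4)
    return json.loads(base64.urlsafe_b64decode(payload))


def check_join_token(token: str, session_name: str,
                     now: Optional[float] = None) -> List[str]:
    """Hypothetical helper: return a list of likely join problems."""
    claims = decode_jwt_payload(token)
    now = time.time() if now is None else now
    problems = []
    if claims.get("exp", 0) <= now:
        problems.append("token expired or missing exp")
    # Assumption: the session name is stored in the "tpc" claim.
    if claims.get("tpc") != session_name:
        problems.append("tpc does not match sessionName")
    return problems
```

An empty list rules out only these two causes; a token signed with the wrong secret still passes this check.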

## SDK initialization fails

- Confirm `InitConfig` sets `domain: "zoom.us"`.
- Request runtime permissions before init/join (camera, microphone, and `BLUETOOTH_CONNECT` on Android 12 and later).
- Catch `PlatformException` from `initSdk` and log its `code`, `message`, and `details`.
- If the UI shows a contradictory status (for example, a success message treated as a failure), normalize the success check so it accepts both the SDK constants and the returned success strings.
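
The last two checks can share one wrapper around the init call. The sketch below models the pattern in Python rather than the plugin's Dart API: `PlatformError` is a stand-in for Flutter's `PlatformException`, and the values in `SUCCESS_VALUES` are hypothetical placeholders to replace with what your SDK version actually returns.

```python
import logging
from typing import Any, Callable

log = logging.getLogger("sdk_init")

# Hypothetical placeholders: one SDK constant and one success string, lowercased.
SUCCESS_VALUES = {"sdk_success", "initialized successfully"}


class PlatformError(Exception):
    """Stand-in for Flutter's PlatformException."""

    def __init__(self, code: str, message: str, details: Any = None):
        super().__init__(message)
        self.code = code
        self.message = message
        self.details = details


def is_success(result: Any) -> bool:
    # Normalize whitespace and case so both forms compare the same way.
    return str(result).strip().lower() in SUCCESS_VALUES


def safe_init(init_sdk: Callable[[], Any]) -> bool:
    """Hypothetical wrapper: run init, log any failure, and return one boolean."""
    try:
        result = init_sdk()
    except PlatformError as err:
        log.error("init failed: code=%s message=%s details=%s",
                  err.code, err.message, err.details)
        return False
    if not is_success(result):
        log.error("init returned unrecognized status: %r", result)
        return False
    return True
```

Driving the UI from the single boolean keeps the status text and the control flow from disagreeing.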

## Event callbacks not handled consistently

- Register the event listener before critical actions such as joining a session, so early events are not missed.
- Avoid scattering listeners across multiple widgets.
- Route all callbacks through a single state-update path.
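
One way to picture this is a single store that receives every SDK callback and notifies widgets of the resulting state. This Python sketch shows the shape only; `SessionStore` and the event names (`session_joined`, `session_left`) are hypothetical and are not plugin identifiers.

```python
from typing import Callable, Dict, List


class SessionStore:
    """Hypothetical store: the only place where SDK events change state."""

    def __init__(self) -> None:
        self.state: Dict[str, bool] = {"in_session": False}
        self._subscribers: List[Callable[[Dict[str, bool]], None]] = []

    def subscribe(self, callback: Callable[[Dict[str, bool]], None]) -> None:
        # Widgets subscribe to the store instead of to the SDK.
        self._subscribers.append(callback)

    def dispatch(self, event: str) -> None:
        # Event names are hypothetical placeholders.
        if event == "session_joined":
            self.state["in_session"] = True
        elif event == "session_left":
            self.state["in_session"] = False
        else:
            return  # Unknown events change nothing and notify no one.
        for callback in self._subscribers:
            callback(dict(self.state))  # Pass a copy so widgets cannot mutate state.
```

Wire the SDK listener to `dispatch` once, before joining, and let every widget read from the store.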

## Media controls appear inconsistent

- Check permission states (camera, microphone, and storage where needed).
- Re-check that SDK helpers are available after a session reconnect.
- Update control status from SDK events instead of optimistically assuming the action succeeded.
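
A minimal sketch of an event-driven mute control, in Python for illustration: a tap only sends a request, and the displayed state changes when the status event arrives. `MicControl`, `send_request`, and `on_status_event` are hypothetical names, not plugin APIs.

```python
from typing import Callable


class MicControl:
    """Hypothetical control whose displayed state follows SDK events only."""

    def __init__(self, send_request: Callable[[bool], None]) -> None:
        self._send_request = send_request  # Stand-in for the SDK mute/unmute call.
        self.muted = True     # Last state confirmed by an event (assumed initial value).
        self.pending = False  # True while a request awaits confirmation.

    def toggle(self) -> None:
        if self.pending:
            return  # Ignore repeated taps until the SDK responds.
        self.pending = True
        self._send_request(not self.muted)

    def on_status_event(self, muted: bool) -> None:
        # The event is the source of truth, even if it contradicts the request.
        self.muted = muted
        self.pending = False
```

If an unmute request is denied (for example, the microphone permission is missing), the control keeps showing muted. A real implementation would also clear `pending` on an error or timeout.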

## Platform-specific issues

- Confirm the iOS/Android native setup matches the installed package versions.
- Do a clean rebuild whenever the plugin or native SDK version changes.
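
Version changes can be detected by fingerprinting the files that pin dependencies. This is a sketch, assuming a standard Flutter layout where `pubspec.lock`, `ios/Podfile.lock`, and `android/app/build.gradle.kts` hold those versions; the helper names and the `.deps_fingerprint` stamp file are hypothetical.

```python
import hashlib
from pathlib import Path

# Assumption: these files pin the plugin and native dependency versions.
TRACKED = ["pubspec.lock", "ios/Podfile.lock", "android/app/build.gradle.kts"]


def fingerprint(root: Path) -> str:
    """Hash the tracked file names and the contents of those that exist."""
    digest = hashlib.sha256()
    for name in TRACKED:
        path = root / name
        digest.update(name.encode())
        if path.is_file():
            digest.update(path.read_bytes())
    return digest.hexdigest()


def needs_clean_build(root: Path) -> bool:
    """Compare against a hypothetical stamp file, then update the stamp."""
    stamp = root / ".deps_fingerprint"
    current = fingerprint(root)
    previous = stamp.read_text() if stamp.is_file() else None
    stamp.write_text(current)
    return current != previous
```

Any edit to a tracked file triggers a clean build, which errs on the side of rebuilding too often.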

## Android compile error: `ZoomVideoSDKDelegate not found`

Symptom:

- The build fails in the generated plugin registration code because `us.zoom.sdk.ZoomVideoSDKDelegate` cannot be found.

Fix:

- Add the Zoom Video SDK Android dependencies to the host app module (`android/app/build.gradle.kts` or the Groovy equivalent), even when the plugin is a local path dependency.
- Rebuild by running `flutter clean`, `flutter pub get`, and `flutter build apk --debug`, in that order.
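
Both fix steps can be sketched as a small script. It assumes the dependency is declared on an `implementation` or `api` line that contains the word "zoom" (a rough heuristic, not a Gradle parser) and that `flutter` is on the `PATH`. The function names are hypothetical.

```python
import re
import subprocess
from typing import Callable

REBUILD_STEPS = [
    ["flutter", "clean"],
    ["flutter", "pub", "get"],
    ["flutter", "build", "apk", "--debug"],
]


def declares_zoom_dependency(gradle_text: str) -> bool:
    # Assumption: the dependency line mentions "zoom"; commented-out lines do not match.
    pattern = r"^\s*(implementation|api)\b.*zoom"
    return re.search(pattern, gradle_text, re.IGNORECASE | re.MULTILINE) is not None


def rebuild(project_dir: str, run: Callable = subprocess.run) -> None:
    """Run each step in order; check=True stops at the first failing command."""
    for step in REBUILD_STEPS:
        run(step, cwd=project_dir, check=True)
```

Pass the contents of the app module's Gradle file to `declares_zoom_dependency`, then call `rebuild(".")` from the project root once it returns `True`.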

## ADB connection issues (physical device)

- If `adb devices` lists no devices, verify that USB or wireless debugging is enabled and that the phone trusts the host.
- For wireless debugging, complete both steps: `adb pair`, then `adb connect`. The pairing port and the connect port are different.
- If the connection drops, rerun `adb connect <ip:connect-port>` and verify with `adb devices -l`.
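
The reconnect-and-verify step can be sketched as follows, assuming pairing is already done, `adb` is on the `PATH`, and the device is listed under its `<ip:connect-port>` address. The helper names are hypothetical.

```python
import subprocess
from typing import Callable, Dict, List


def run_adb(args: List[str]) -> str:
    """Run adb and return its standard output."""
    result = subprocess.run(["adb", *args], capture_output=True, text=True, check=True)
    return result.stdout


def parse_devices(output: str) -> Dict[str, str]:
    """Map each serial in `adb devices -l` output to its state."""
    devices = {}
    for line in output.splitlines():
        fields = line.split()
        # Skip blank lines, the header, and "* daemon ..." messages.
        if len(fields) < 2 or line.startswith(("List of devices", "*")):
            continue
        devices[fields[0]] = fields[1]
    return devices


def ensure_connected(address: str, adb: Callable[[List[str]], str] = run_adb) -> bool:
    """Reconnect if needed, then report whether the device state is "device"."""
    if parse_devices(adb(["devices", "-l"])).get(address) == "device":
        return True
    adb(["connect", address])
    # Check the device list again rather than trusting the connect message.
    return parse_devices(adb(["devices", "-l"])).get(address) == "device"
```

A state of `unauthorized` means the phone has not yet trusted the host, so accept the debugging prompt on the device before retrying.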
