# Deprecations and Contradictions

The issues below were observed in the freshly crawled docs and API reference, plus the local package archive.

## 1. Prompt reference was missing/invalid

- The input prompt had `reference: o`, which does not identify a usable reference source.
- The Flutter reference actually used was discovered through links in the docs and crawled from `sdk/custom/flutter/index.html`.

## 2. Version metadata mismatch in package archive

- The archive filename indicates `2.4.0`.
- `pubspec.yaml` and the changelog inside the archive reference `2.3.10`.

Action: treat the archive name and the package metadata as independent signals; verify the actual package version fields before rollout.
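
A minimal sketch of that check, reading each version signal separately and flagging disagreement. The helper names, the archive name, and the package name are hypothetical. It assumes plain `x.y.z` versions and a changelog whose newest entry is the first Markdown heading that starts with a version.

```python
import re

# Assumption: versions are plain x.y.z (pre-release/build suffixes are ignored).
VERSION = r"(\d+\.\d+\.\d+)"


def first_match(pattern, text):
    """Return the first captured version in text, or None if there is none."""
    match = re.search(pattern, text, re.MULTILINE)
    return match.group(1) if match else None


def collect_versions(archive_name, pubspec_text, changelog_text):
    """Hypothetical helper: extract each version signal independently."""
    return {
        "archive": first_match(VERSION, archive_name),
        # Only the top-level `version:` key, not indented dependency entries.
        "pubspec": first_match(r"^version:\s*['\"]?" + VERSION, pubspec_text),
        # Assumption: the first versioned heading is the newest release.
        "changelog": first_match(r"^#+\s*\[?v?" + VERSION, changelog_text),
    }


def versions_agree(versions):
    """True only when every source has a version and all are identical."""
    values = set(versions.values())
    return None not in values and len(values) == 1


# Hypothetical inputs that mirror the mismatch described in this section.
found = collect_versions(
    "example-sdk-2.4.0.zip",
    "name: example_sdk\nversion: 2.3.10\n",
    "## 2.3.10\n- example entry\n",
)
print(found)                  # {'archive': '2.4.0', 'pubspec': '2.3.10', 'changelog': '2.3.10'}
print(versions_agree(found))  # False
```

A missing version counts as a failure, so an unparseable file blocks rollout instead of passing silently.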

## 3. Docs/package age drift indicators

- Some docs mention package versions and setup patterns that may lag behind the current wrappers.
- The API reference is very large, and its helpers, enums, and errors are highly version-sensitive.

Action: pin tested versions and maintain an internal compatibility matrix.
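
One possible way to enforce both parts of that action is a pre-rollout gate. In `pubspec.yaml`, a bare version such as `2.3.10` is an exact pin, while a caret constraint such as `^2.3.10` allows newer compatible releases. The helper name, the matrix shape, and the matrix contents below are hypothetical placeholders, not real test results.

```python
import re

# Hypothetical placeholder matrix: package version -> platforms tested.
# Replace with your own test results.
TESTED = {
    "2.3.10": {"android", "ios"},
}


def rollout_problems(constraint, platforms, matrix):
    """Hypothetical helper: list reasons a dependency constraint should not ship."""
    # Assumption: only a bare x.y.z counts as a pin; ranges and carets are rejected.
    if not re.fullmatch(r"\d+\.\d+\.\d+", constraint):
        return [f"not an exact pin: {constraint}"]
    # Any target platform absent from the matrix for this version is untested.
    untested = sorted(set(platforms) - matrix.get(constraint, set()))
    return [f"{constraint} untested on {platform}" for platform in untested]


targets = ["android", "ios"]
print(rollout_problems("2.3.10", targets, TESTED))   # []
print(rollout_problems("^2.3.10", targets, TESTED))  # ['not an exact pin: ^2.3.10']
print(rollout_problems("2.4.0", targets, TESTED))
```

Rejecting ranges first matters because a matrix row only describes the exact version that was tested.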

## 4. Crawl completeness note

- The reference crawl completed with one page-level error across a very large set of pages, so that page may be missing from the local copy.
- If a specific symbol cannot be found, run a targeted recrawl of the missing pages.
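
A sketch of how a targeted recrawl could be planned, assuming the crawl result is a mapping from page path to page text, with `None` for pages that failed. Apart from `sdk/custom/flutter/index.html`, the paths, symbol names, and helper name are hypothetical.

```python
import re


def plan_recrawl(symbol, crawl):
    """Hypothetical helper: return failed pages to recrawl if symbol is not found."""
    # Whole-word match so a short symbol does not match inside a longer name.
    pattern = re.compile(r"\b" + re.escape(symbol) + r"\b")
    if any(text is not None and pattern.search(text) for text in crawl.values()):
        return []  # Symbol is already present in a crawled page.
    # Assumption: failed pages are stored as None.
    return sorted(path for path, text in crawl.items() if text is None)


# Hypothetical crawl result with one page-level error.
crawl = {
    "sdk/custom/flutter/index.html": "ExampleHelper ExampleErrorCode",
    "example/failed-page.html": None,
}
print(plan_recrawl("ExampleHelper", crawl))  # []
print(plan_recrawl("ExampleError", crawl))   # ['example/failed-page.html']
```

If the symbol is still absent once the failed pages are fetched, a version mismatch between docs and package is one likely cause to check.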
