# Version Drift

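The Flutter wrapper, the native SDKs it wraps, and the docs can drift independently, so a version change in one does not guarantee a matching change in the others.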
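
One way to make drift visible is to record the version of each layer from a build you know works and compare it with what you have now. This is a minimal sketch, assuming you collect the version strings yourself; the `find_drift` helper, the layer names, and the version values are hypothetical placeholders, not real SDK releases.

```python
def find_drift(known_good, current):
    """Return {layer: (old, new)} for every layer whose version differs.

    Hypothetical helper. A layer missing on one side is reported as None.
    """
    layers = sorted(set(known_good) | set(current))
    return {
        layer: (known_good.get(layer), current.get(layer))
        for layer in layers
        if known_good.get(layer) != current.get(layer)
    }


# Assumption: placeholder layer names and versions, not real releases.
known_good = {"wrapper": "1.0.0", "android_sdk": "1.0.0", "ios_sdk": "1.0.0", "docs": "1.0.0"}
current = {"wrapper": "1.1.0", "android_sdk": "1.1.0", "ios_sdk": "1.0.0", "docs": "1.0.0"}

drift = find_drift(known_good, current)
for layer, (old, new) in drift.items():
    print(f"{layer}: {old} -> {new}")
# android_sdk: 1.0.0 -> 1.1.0
# wrapper: 1.0.0 -> 1.1.0
```

In this sample the wrapper and Android SDK moved while the iOS SDK and docs did not, which is the kind of partial upgrade worth investigating.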

## Upgrade checklist

1. Compare the wrapper's version metadata and changelog against the actual package contents.
2. Re-validate API enum names and helper method signatures against the upgraded package.
3. Re-test the full lifecycle: init -> join -> media -> leave -> cleanup.
4. Re-check event constants and error-handling mappings.
5. Re-run smoke tests for whichever of chat, share, recording, and transcription your app uses.
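
The enum check in step 2 can be partly automated by diffing enum members between the old and new package source. This is a minimal sketch, assuming plain Dart `enum Name { a, b }` declarations with no comments, constructors, or methods inside the braces; `DemoError`, its values, and both helper functions are hypothetical and are not part of the Zoom SDK.

```python
import re

# Assumption: simple Dart enums only (comma-separated names, no nested braces).
ENUM_RE = re.compile(r"\benum\s+(\w+)\s*\{([^}]*)\}")


def enum_members(source):
    """Hypothetical helper: collect 'EnumName.value' strings from source text."""
    members = set()
    for name, body in ENUM_RE.findall(source):
        for value in body.split(","):
            value = value.strip()
            if value:  # skip the empty entry left by a trailing comma
                members.add(f"{name}.{value}")
    return members


def diff_enums(old_source, new_source):
    """Hypothetical helper: list members removed from or added to the new source."""
    old, new = enum_members(old_source), enum_members(new_source)
    return {"removed": sorted(old - new), "added": sorted(new - old)}


# Hypothetical Dart snippets standing in for two package versions.
old_source = "enum DemoError { success, joinFailed }"
new_source = "enum DemoError { success, sessionJoinFailed, timeout, }"

report = diff_enums(old_source, new_source)
print(report["removed"])  # ['DemoError.joinFailed']
print(report["added"])  # ['DemoError.sessionJoinFailed', 'DemoError.timeout']
```

A rename shows up as one removed entry plus one added entry. Removed members point to references you need to update, and added members may need new branches in the error-handling mappings from step 4. If the wrapper exposes constants as class fields instead of enums, the pattern would need to change.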
