# Video SDK iOS 5-Minute Preflight Runbook

Run these checks before deep debugging to rule out common setup mistakes.

## Skill Doc Standard Note

- Skill entrypoint is `SKILL.md`.
- This runbook is an operational convention (recommended), not a required skill file.
- SDK/API names can drift between versions; validate current names against the official docs or the raw docs in the repo (see Source Checkpoints) before release.

## 1) Confirm Integration Surface

- Confirm this is a Video SDK custom session flow for iOS (not Meeting SDK).
- Verify that UI and app state are driven by Video SDK session events, not Meeting SDK semantics.
- If you reach the iOS SDK through a wrapper platform, check that state stays synchronized across the JS/native bridge.

## 2) Confirm Required Credentials

- Video SDK app credentials (SDK Key/Secret) are stored server-side, not shipped in the iOS app.
- The session JWT is generated by the backend.
- Session fields (`sessionName`, `userName`, role type) are resolved before join.

## 3) Confirm Lifecycle Order

1. Initialize the SDK client/context and register event listeners.
2. Fetch a session token generated by the backend.
3. Join the session and establish media streams.
4. Handle participant, media, and control events while the session is active.
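
One way to catch ordering mistakes early is a small guard that rejects out-of-order steps. This is an SDK-independent sketch; `Stage` and `LifecycleGuard` are hypothetical names, not Video SDK types, and the same idea ports directly to a Swift enum.

```python
from enum import IntEnum


class Stage(IntEnum):
    # Hypothetical stages mirroring the lifecycle order.
    NEW = 0
    INITIALIZED = 1  # client ready and listeners registered
    TOKEN_READY = 2  # token received from the backend
    JOINED = 3       # session joined, events may be handled


class LifecycleGuard:
    """Hypothetical helper that allows only one forward step at a time."""

    def __init__(self):
        self.stage = Stage.NEW

    def advance(self, target: Stage) -> None:
        # Reject skipped or repeated steps, e.g. joining without a token.
        if target != self.stage + 1:
            raise RuntimeError(f"cannot go from {self.stage.name} to {target.name}")
        self.stage = target

    def require_active(self) -> None:
        # Call this before acting on participant/media/control events.
        if self.stage != Stage.JOINED:
            raise RuntimeError(f"session not active (stage: {self.stage.name})")


guard = LifecycleGuard()
for step in (Stage.INITIALIZED, Stage.TOKEN_READY, Stage.JOINED):
    guard.advance(step)
guard.require_active()
```

Registering listeners as part of initialization means callbacks fired during join have somewhere to land.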

## 4) Confirm Event/State Handling

- Key participant state by user ID and session ID.
- Reconcile local state on every subscribe/unsubscribe transition for video, audio, and share streams.
- Treat reconnect and device-change events as first-class state transitions.
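
These rules can be sketched as a single reducer that every callback feeds into. The event names and fields are hypothetical, not SDK callbacks.

```python
from dataclasses import dataclass, field


@dataclass
class SessionState:
    # Maps (session_id, user_id) to the set of subscribed stream kinds.
    participants: dict = field(default_factory=dict)
    # Maps a device kind (e.g. "mic") to the active device ID.
    devices: dict = field(default_factory=dict)
    connection: str = "connected"

    def apply(self, event: dict) -> None:
        # Event shapes are hypothetical; map real SDK callbacks onto them.
        kind = event["type"]
        key = (event.get("session_id"), event.get("user_id"))
        if kind == "user_joined":
            self.participants.setdefault(key, set())
        elif kind == "user_left":
            self.participants.pop(key, None)
        elif kind == "subscribed" and key in self.participants:
            self.participants[key].add(event["stream"])
        elif kind == "unsubscribed" and key in self.participants:
            # discard() tolerates duplicate unsubscribe events.
            self.participants[key].discard(event["stream"])
        elif kind == "reconnecting":
            self.connection = "reconnecting"
        elif kind == "reconnected":
            self.connection = "connected"
        elif kind == "device_changed":
            self.devices[event["device_kind"]] = event["device_id"]
```

Stream events for unknown participants are ignored, so a late callback cannot resurrect a user who already left.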

## 5) Confirm Cleanup + Upgrade Posture

- Leave or end the session, then release helper and client resources.
- Remove listeners on leave to avoid duplicate callbacks on rejoin.
- Re-check SDK version compatibility before deploying an update.
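
A minimal sketch of pairing each setup step with its teardown so cleanup runs in reverse order and is safe to repeat. `FakeClient` and `SessionScope` are hypothetical stand-ins rather than SDK types.

```python
from contextlib import ExitStack


class FakeClient:
    """Hypothetical stand-in for the SDK client; records calls in order."""

    def __init__(self):
        self.listeners = []
        self.calls = []

    def add_listener(self, listener):
        self.listeners.append(listener)
        self.calls.append("add_listener")

    def remove_listener(self, listener):
        self.listeners.remove(listener)
        self.calls.append("remove_listener")

    def join(self):
        self.calls.append("join")

    def leave(self):
        self.calls.append("leave")


class SessionScope:
    """Hypothetical owner of one join/leave cycle."""

    def __init__(self, client):
        self._client = client
        self._cleanup = ExitStack()

    def start(self, listener):
        self.stop()  # tear down any previous cycle so listeners never stack
        self._client.add_listener(listener)
        self._cleanup.callback(self._client.remove_listener, listener)
        self._client.join()
        self._cleanup.callback(self._client.leave)

    def stop(self):
        # Runs callbacks last-in-first-out; a second call is a no-op.
        self._cleanup.close()
```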

## 6) Quick Probes

- Token issuance and join succeed end-to-end at least once.
- Audio/video publish and subscribe operations complete and fire the expected callbacks.
- Leave and rejoin work without leaking listeners or stream state.
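
The leave/rejoin probe can be made measurable by counting callbacks per event on each cycle. In this sketch, `probe_rejoin` and its three hooks are hypothetical; wire them to your own join, leave, and test-event paths.

```python
def probe_rejoin(join, leave, fire_event, cycles=3):
    """Hypothetical probe: return callbacks received per event, per cycle."""
    hits = []
    counts = []
    for _ in range(cycles):
        join(hits.append)  # join registers a listener for this cycle
        hits.clear()       # ignore anything delivered during join
        fire_event()       # trigger exactly one known event
        counts.append(len(hits))
        leave()
    return counts


# In-memory stand-in for a listener registry (not an SDK API).
listeners = []


def fire():
    for listener in listeners:
        listener("event")


clean = probe_rejoin(listeners.append, listeners.clear, fire)  # [1, 1, 1]
leaky = probe_rejoin(listeners.append, lambda: None, fire)     # [1, 2, 3]
```

A count that grows with each cycle points to listeners surviving leave.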

## 7) Fast Decision Tree

- Join fails immediately -> check for an invalid or expired token, or session fields that do not match the token.
- Media state is stuck -> check listener binding and registration order, then permissions and devices.
- Behavior is inconsistent after an update -> check for a wrapper/native SDK version mismatch.
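
For the join-failure branch, decoding the token payload locally can separate expiry from a field mismatch. This sketch does not verify the signature; `diagnose_join_failure` is hypothetical, and the `tpc` claim holding the session name is an assumption to confirm against current docs.

```python
import base64
import json
import time


def diagnose_join_failure(token, session_name, now=None):
    """Hypothetical triage helper: list likely causes (signature NOT checked)."""
    parts = token.split(".")
    if len(parts) != 3:
        return ["malformed token"]
    # Restore the base64 padding that JWT encoding strips.
    segment = parts[1] + "=" * (-len(parts[1]) % 4)
    try:
        claims = json.loads(base64.urlsafe_b64decode(segment))
    except ValueError:  # covers bad base64, bad UTF-8, and bad JSON
        return ["malformed token"]
    if not isinstance(claims, dict):
        return ["malformed token"]

    current = time.time() if now is None else now
    problems = []
    expires = claims.get("exp")
    if not isinstance(expires, (int, float)) or expires <= current:
        problems.append("missing or expired exp")
    # Assumption: the session name is carried in the "tpc" claim.
    if claims.get("tpc") != session_name:
        problems.append("session name mismatch")
    return problems
```

An empty result does not prove the token is valid; a wrong SDK secret would still fail at join.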

## 8) Source Checkpoints

### Official docs

- https://developers.zoom.us/docs/video-sdk/ios/
- https://marketplacefront.zoom.us/sdk/custom/ios/annotated.html

### Raw docs in repo

- `tools/zoom-crawler/raw-docs/developers.zoom.us/docs/video-sdk/ios/`
- `tools/zoom-crawler/raw-docs/marketplacefront.zoom.us/sdk/video-sdk/ios/`
