---
name: zoom-video-sdk-ios
description: |
  Zoom Video SDK for native iOS apps. Use when building custom iOS video sessions with
  full UI control, token-based session auth, and event-driven media and participant flows.
user-invocable: false
triggers:
  - "video sdk ios"
  - "zoom video ios"
  - "ios custom video"
  - "xcframework video sdk"
  - "ios video session"
---

# Zoom Video SDK (iOS)

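Use this skill when building custom video sessions in a native iOS app, where you control the full UI, authenticate sessions with tokens, and handle media and participant changes through events.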

## Start Here

1. [ios.md](ios.md)
2. [concepts/lifecycle-workflow.md](concepts/lifecycle-workflow.md)
3. [concepts/architecture.md](concepts/architecture.md)
4. [examples/session-join-pattern.md](examples/session-join-pattern.md)
5. [scenarios/high-level-scenarios.md](scenarios/high-level-scenarios.md)
6. [references/ios-reference-map.md](references/ios-reference-map.md)
7. [references/environment-variables.md](references/environment-variables.md)
8. [references/versioning-and-compatibility.md](references/versioning-and-compatibility.md)
9. [troubleshooting/common-issues.md](troubleshooting/common-issues.md)

## Key Sources

- Docs: https://developers.zoom.us/docs/video-sdk/ios/
- API reference: https://marketplacefront.zoom.us/sdk/custom/ios/annotated.html
- Broader Video SDK guide: [../SKILL.md](../SKILL.md)

## Operations

- 5-minute preflight and debugging checklist: [RUNBOOK.md](RUNBOOK.md)
