# iOS Architecture Concept

```mermaid
flowchart LR
  UI[SwiftUI/UIKit] --> Store[Session Store / Coordinator]
  Store --> SDK[Zoom Video SDK iOS]
  Store --> TokenAPI[Token API]
  TokenAPI --> Signer[Server JWT Signer]
  SDK --> Delegates[SDK Delegate Callbacks]
  Delegates --> Store
```
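The diagram's edges can be sketched as a minimal Swift example: the store fetches a token, hands it to the SDK layer, and updates its state only when a callback arrives. Every type and method name here (`TokenProviding`, `VideoSessionClient`, `SessionEvents`, `SessionStore`, and the stubs) is hypothetical and is not part of the Zoom Video SDK. The sketch assumes a thin adapter wraps the real SDK and forwards its delegate callbacks on the main thread.

```swift
// All names below are hypothetical, not Zoom Video SDK APIs.

/// Store -> Token API. The JWT is signed on the server, never in the app.
protocol TokenProviding {
    func fetchToken(sessionName: String,
                    completion: @escaping (Result<String, Error>) -> Void)
}

/// Delegate callbacks -> Store. Assumed to be delivered on the main thread.
protocol SessionEvents: AnyObject {
    func sessionDidJoin()
    func sessionDidLeave()
}

/// Store -> SDK. A real adapter would wrap the SDK behind this protocol.
protocol VideoSessionClient: AnyObject {
    var events: SessionEvents? { get set }
    func join(sessionName: String, token: String)
}

/// UI -> Store. The UI calls `join` and reads state; it never touches the SDK.
final class SessionStore: SessionEvents {
    private(set) var isJoined = false
    private(set) var lastError: Error?
    private let tokens: TokenProviding
    private let client: VideoSessionClient

    init(tokens: TokenProviding, client: VideoSessionClient) {
        self.tokens = tokens
        self.client = client
        client.events = self
    }

    func join(sessionName: String) {
        tokens.fetchToken(sessionName: sessionName) { [weak self] result in
            switch result {
            case .success(let token):
                self?.client.join(sessionName: sessionName, token: token)
            case .failure(let error):
                self?.lastError = error
            }
        }
    }

    // `isJoined` changes only in response to callbacks.
    func sessionDidJoin() { isJoined = true }
    func sessionDidLeave() { isJoined = false }
}

// Stubs standing in for the backend and the SDK adapter.
struct StubTokens: TokenProviding {
    func fetchToken(sessionName: String,
                    completion: @escaping (Result<String, Error>) -> Void) {
        completion(.success("test-token"))
    }
}

final class StubClient: VideoSessionClient {
    weak var events: SessionEvents?   // weak, because the store retains the client
    private(set) var receivedToken: String?

    func join(sessionName: String, token: String) {
        receivedToken = token
        events?.sessionDidJoin()
    }
}

let client = StubClient()
let store = SessionStore(tokens: StubTokens(), client: client)
store.join(sessionName: "demo")
print(store.isJoined)   // prints "true"
```

Because the store depends only on protocols, it can be exercised with stubs like these, without a device or a live session.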

## Design guidance

- Use a coordinator/store layer to isolate SDK-specific logic.
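- Keep join/start/leave actions explicit and serial: begin an action only after the previous one has finished.
- Render participant tiles only from state updated by SDK delegate callbacks, not from actions the UI has requested.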
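
One way to apply the serial-action and tile rules is a small queue inside the coordinator, sketched here. It assumes "start" means starting video, and that an adapter translates SDK delegate callbacks into the `SDKEvent` cases on a single thread. `SessionAction`, `SDKEvent`, and `SessionCoordinator` are hypothetical names, and the failure policy is an illustrative choice rather than SDK behavior.

```swift
// All names below are hypothetical, not Zoom Video SDK APIs.
enum SessionAction: String { case join, startVideo, leave }

/// Events an adapter is assumed to derive from SDK delegate callbacks.
enum SDKEvent {
    case completed(SessionAction)
    case failed(SessionAction)
    case userJoined(String)
    case userLeft(String)
}

final class SessionCoordinator {
    /// Participant IDs to render; mutated only in `handle(_:)`.
    private(set) var tiles: [String] = []
    private var queue: [SessionAction] = []
    private var inFlight: SessionAction?
    private let send: (SessionAction) -> Void   // forwards an action to the SDK adapter

    init(send: @escaping (SessionAction) -> Void) { self.send = send }

    /// UI entry point: enqueue the action; it runs once nothing is in flight.
    func request(_ action: SessionAction) {
        queue.append(action)
        runNext()
    }

    /// Delegate entry point.
    func handle(_ event: SDKEvent) {
        switch event {
        case .completed(let action):
            guard action == inFlight else { return }   // ignore unrelated callbacks
            if action == .leave { tiles.removeAll() }
            inFlight = nil
            runNext()
        case .failed(let action):
            guard action == inFlight else { return }
            // Assumed policy: queued work is dropped when the join fails.
            if action == .join { queue.removeAll() }
            inFlight = nil
            runNext()
        case .userJoined(let id):
            if !tiles.contains(id) { tiles.append(id) }
        case .userLeft(let id):
            tiles.removeAll { $0 == id }
        }
    }

    private func runNext() {
        guard inFlight == nil, !queue.isEmpty else { return }
        let next = queue.removeFirst()
        inFlight = next
        send(next)
    }
}

var sent: [String] = []
let coordinator = SessionCoordinator { sent.append($0.rawValue) }
coordinator.request(.join)
coordinator.request(.startVideo)        // queued until the join completes
print(sent)                             // prints ["join"]
coordinator.handle(.completed(.join))
coordinator.handle(.userJoined("alice"))
print(sent, coordinator.tiles)          // prints ["join", "startVideo"] ["alice"]
```

Requesting an action never changes `tiles`, so the UI cannot show a participant the SDK has not reported.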
