# iOS Lifecycle Workflow

```mermaid
flowchart TD
  A[Request token] --> B[SDK init]
  B --> C[Register delegates]
  C --> D[Join session]
  D --> E[Start/stop local media]
  E --> F[Render remote state from events]
  F --> G[Leave and clean up]
```
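
The diagram can be read as an ordered set of phases, and a small guard can catch out-of-order calls such as joining before delegates are registered. This is a minimal sketch. `LifecyclePhase` and `LifecycleTracker` are hypothetical app-side types, not Video SDK APIs, and allowing an early exit from any phase is an assumption the diagram does not show.

```swift
/// Hypothetical app-side phases mirroring the diagram (not Video SDK types).
enum LifecyclePhase: Int {
    case idle
    case requestToken
    case sdkInit
    case registerDelegates
    case joinSession
    case localMedia
    case renderRemoteState
    case leaveAndCleanUp
}

/// Hypothetical helper that accepts only in-order transitions.
struct LifecycleTracker {
    private(set) var phase: LifecyclePhase = .idle

    /// Moves to `next` and returns true if the transition is allowed.
    /// Otherwise leaves `phase` unchanged and returns false.
    @discardableResult
    mutating func advance(to next: LifecyclePhase) -> Bool {
        let isNextStep = next.rawValue == phase.rawValue + 1
        // Assumption: the app may bail out to cleanup from any earlier phase.
        let isEarlyExit = next == .leaveAndCleanUp && phase != .leaveAndCleanUp
        guard isNextStep || isEarlyExit else { return false }
        phase = next
        return true
    }
}

var tracker = LifecycleTracker()
tracker.advance(to: .requestToken)
tracker.advance(to: .sdkInit)
// Rejected: delegates have not been registered yet.
let joinedEarly = tracker.advance(to: .joinSession)
print(joinedEarly) // prints "false"
```

Rejecting the early join matters because a delegate attached after the join call could miss the join success callback.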

## Operational sequence

1. Request a token from the backend.
2. Initialize the Video SDK and attach delegates before joining.
3. Join the session with the token, the session name (topic), and a display name.
4. Start local media only after the join success callback fires.
5. Treat participant and media callbacks as the source of truth for remote state.
6. Clean up delegates and session resources on exit.
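
The steps above can be sketched as a coordinator that starts media from the join callback and derives remote state only from events. Every name here (`VideoClient`, `SessionEvents`, `SessionCoordinator`, `RecordingClient`, and their methods) is a hypothetical stand-in rather than the Video SDK's API. The sketch also omits error handling.

```swift
/// Hypothetical callbacks standing in for the SDK's delegate methods.
protocol SessionEvents: AnyObject {
    func didJoin()
    func participantJoined(_ id: String)
    func participantLeft(_ id: String)
    func videoChanged(_ id: String, isOn: Bool)
}

/// Hypothetical wrapper around the SDK; map these calls to the real API.
protocol VideoClient: AnyObject {
    var delegate: SessionEvents? { get set }
    func initialize()
    func join(session: String, displayName: String, token: String)
    func startLocalMedia()
    func leave()
    func cleanUp()
}

/// Hypothetical coordinator that owns the session sequence.
final class SessionCoordinator: SessionEvents {
    private let client: VideoClient
    /// Participant ID to video-on flag, populated only by callbacks.
    private(set) var remoteVideo: [String: Bool] = [:]

    init(client: VideoClient) { self.client = client }

    func start(session: String, displayName: String,
               fetchToken: (@escaping (String) -> Void) -> Void) {
        // Step 1: obtain the token (fetchToken stands in for the backend call).
        fetchToken { [weak self] token in
            guard let self = self else { return }
            // Step 2: initialize and attach the delegate before joining.
            self.client.initialize()
            self.client.delegate = self
            // Step 3: join; local media is deliberately not started here.
            self.client.join(session: session, displayName: displayName, token: token)
        }
    }

    // Step 4: start local media once the join succeeds.
    func didJoin() { client.startLocalMedia() }

    // Step 5: update remote state from participant and media events.
    func participantJoined(_ id: String) { remoteVideo[id] = false }
    func participantLeft(_ id: String) { remoteVideo.removeValue(forKey: id) }
    func videoChanged(_ id: String, isOn: Bool) { remoteVideo[id] = isOn }

    // Step 6: leave, detach the delegate, and release resources.
    func stop() {
        client.leave()
        client.delegate = nil
        client.cleanUp()
        remoteVideo.removeAll()
    }
}

/// Hypothetical test double that records call order instead of using the network.
final class RecordingClient: VideoClient {
    weak var delegate: SessionEvents?
    private(set) var calls: [String] = []
    func initialize() { calls.append("initialize") }
    func join(session: String, displayName: String, token: String) { calls.append("join") }
    func startLocalMedia() { calls.append("startLocalMedia") }
    func leave() { calls.append("leave") }
    func cleanUp() { calls.append("cleanUp") }
}

let client = RecordingClient()
let coordinator = SessionCoordinator(client: client)
coordinator.start(session: "demo", displayName: "Alex") { done in done("placeholder-token") }
client.delegate?.didJoin()                      // simulate the join success callback
client.delegate?.participantJoined("u1")        // simulate a remote participant joining
client.delegate?.videoChanged("u1", isOn: true) // simulate that participant's video turning on
let videoBeforeExit = coordinator.remoteVideo
coordinator.stop()
```

Because only callbacks add or change entries in `remoteVideo`, the UI reflects what the session reported rather than what the app expected.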
