# iOS Session Join Pattern

```swift
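// Assumes `tokenClient`, `videoSDK`, and `initParams` are properties of the enclosing type.
func joinSession(sessionName: String, userName: String) async throws {
  // Fetch a token for this session and user before calling the SDK.
  let token = try await tokenClient.fetchVideoToken(sessionName: sessionName, userName: userName)

  // Initialize the SDK, then set the delegate before joining so join callbacks are received.
  try videoSDK.initialize(with: initParams)
  videoSDK.delegate = self

  // Request the join with the fetched token.
  try videoSDK.joinSession(
    sessionName: sessionName,
    userName: userName,
    token: token
  )

  // Simplified: media starts here without waiting for the join callback.
  try videoSDK.audioHelper.startAudio()
  try videoSDK.videoHelper.startVideo()
}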
```
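
The function above starts audio and video as soon as the join call returns. The following is a minimal sketch of one way to defer media until the join callback arrives, assuming the SDK reports the join result through its delegate. `SessionClient`, `JoinCoordinator`, and their methods are hypothetical names used for illustration, not SDK APIs.

```swift
/// Hypothetical app-level wrapper around the SDK calls (not an SDK type).
protocol SessionClient: AnyObject {
  func join(sessionName: String, userName: String, token: String) throws
  func startAudio() throws
  func startVideo() throws
}

/// Hypothetical coordinator that starts media only after a confirmed join.
final class JoinCoordinator {
  enum State: Equatable { case idle, joining, joined, failed }

  private(set) var state = State.idle
  private let client: SessionClient

  init(client: SessionClient) {
    self.client = client
  }

  /// Requests the join; ignored while a join is pending or already complete.
  func join(sessionName: String, userName: String, token: String) throws {
    guard state == .idle || state == .failed else { return }
    state = .joining
    do {
      try client.join(sessionName: sessionName, userName: userName, token: token)
    } catch {
      state = .failed
      throw error
    }
  }

  /// Assumed to be called from the delegate's join-success callback.
  func handleJoinSucceeded() throws {
    // The guard keeps a repeated callback from starting media twice.
    guard state == .joining else { return }
    state = .joined
    try client.startAudio()
    try client.startVideo()
  }

  /// Assumed to be called from the delegate's join-failure callback.
  func handleJoinFailed() {
    guard state == .joining else { return }
    state = .failed
  }
}
```

The coordinator holds unsynchronized state, so call it from a single thread, such as the main thread.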

## Notes

- When possible, start audio and video only after the successful join callback fires.
- Handle token expiry explicitly, with a defined path for refreshing the token and rejoining.
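
One way to keep expiry handling explicit is to reduce it to a single decision function. This is a minimal sketch, assuming the app knows the token's expiry time and whether it is currently connected. `TokenAction`, `nextTokenAction`, and the 60-second margin are hypothetical choices, not SDK behavior.

```swift
import Foundation

/// Hypothetical set of app-level responses to the current token state.
enum TokenAction: Equatable {
  case keep              // Connected and the token is still valid.
  case refresh           // Connected; fetch a new token ahead of any rejoin.
  case rejoin            // Disconnected; the current token can be reused.
  case refreshThenRejoin // Disconnected; fetch a new token before rejoining.
}

/// Hypothetical helper. `margin` (assumed default: 60 seconds) treats a
/// token that is about to expire as already expired.
func nextTokenAction(
  expiresAt: Date,
  isConnected: Bool,
  now: Date = Date(),
  margin: TimeInterval = 60
) -> TokenAction {
  let needsRefresh = expiresAt.timeIntervalSince(now) <= margin
  switch (isConnected, needsRefresh) {
  case (true, false): return .keep
  case (true, true): return .refresh
  case (false, false): return .rejoin
  case (false, true): return .refreshThenRejoin
  }
}
```

Passing `now` as a parameter keeps the policy testable without waiting for a real token to expire. For example, a disconnected client whose token has 30 seconds left gets `.refreshThenRejoin` under the default margin.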
