# iOS Video SDK Overview

## What this platform skill is for

- Building custom iOS video experiences with UIKit or SwiftUI
- Managing session state with token-based joins and event callbacks
- Supporting camera, microphone, screen share, chat, and optional advanced media flows

## Primary implementation path

1. The backend generates a short-lived Video SDK token.
2. The app initializes the Video SDK and registers its delegates.
3. The app joins the session with the user's identity and the token.
4. The app maps participant and media delegate events to UI state.
5. The app handles leave and disconnect events with explicit cleanup.

## Prerequisites

- An iOS project with the Video SDK binary integrated
- A backend service that generates tokens
- Permission handling for the camera and microphone
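
iOS requires usage-description strings in `Info.plist` before an app can access the camera or microphone. One way to catch a missing entry early is a small preflight check like the sketch below. It assumes these two keys are the only ones your app needs, and `missing_usage_descriptions` is a hypothetical helper name.

```python
import plistlib

# Assumption: camera and microphone are the only protected resources in use.
REQUIRED_KEYS = ("NSCameraUsageDescription", "NSMicrophoneUsageDescription")


def missing_usage_descriptions(plist_bytes):
    """Hypothetical helper: list required keys that are absent or blank."""
    # plistlib detects XML and binary plists automatically.
    info = plistlib.loads(plist_bytes)
    return [key for key in REQUIRED_KEYS if not str(info.get(key, "")).strip()]
```

Run it against the `Info.plist` inside the built app, since Xcode can generate entries from build settings. The keys only supply the prompt text; the app still has to handle a user who denies access at runtime.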

## Important notes

- Keep the SDK key and secret on the backend only; never ship them in the app bundle.
- Prefer a deterministic session state machine so the UI cannot drift out of sync with the session.
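
A deterministic state machine can be as small as a transition table, sketched here in Python; the same shape maps to a Swift `enum` with a `switch`. The state and event names are hypothetical and are not SDK identifiers. The sketch assumes the app translates each user action and delegate callback into one of these events.

```python
from enum import Enum, auto


class State(Enum):
    """Hypothetical session states that drive the UI."""
    IDLE = auto()
    JOINING = auto()
    JOINED = auto()
    LEAVING = auto()


class Event(Enum):
    """Hypothetical events, translated from user actions and delegate callbacks."""
    JOIN_REQUESTED = auto()
    JOIN_SUCCEEDED = auto()
    JOIN_FAILED = auto()
    LEAVE_REQUESTED = auto()
    DISCONNECTED = auto()


# Every legal (state, event) pair and the state it leads to.
TRANSITIONS = {
    (State.IDLE, Event.JOIN_REQUESTED): State.JOINING,
    (State.JOINING, Event.JOIN_SUCCEEDED): State.JOINED,
    (State.JOINING, Event.JOIN_FAILED): State.IDLE,
    (State.JOINING, Event.LEAVE_REQUESTED): State.LEAVING,
    (State.JOINING, Event.DISCONNECTED): State.IDLE,
    (State.JOINED, Event.LEAVE_REQUESTED): State.LEAVING,
    (State.JOINED, Event.DISCONNECTED): State.IDLE,
    (State.LEAVING, Event.JOIN_FAILED): State.IDLE,
    (State.LEAVING, Event.DISCONNECTED): State.IDLE,
}


class Session:
    def __init__(self, cleanup):
        self.state = State.IDLE
        self._cleanup = cleanup  # releases media and clears participant UI

    def handle(self, event):
        """Apply an event; pairs missing from the table leave the state unchanged."""
        previous = self.state
        self.state = TRANSITIONS.get((previous, event), previous)
        # Clean up once per return to IDLE, whichever path led there.
        if self.state is State.IDLE and previous is not State.IDLE:
            self._cleanup()
        return self.state
```

Because unlisted pairs are ignored, a late join confirmation cannot reopen the call screen after the user has asked to leave, and a duplicate disconnect does not trigger cleanup twice.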

## Source links

- Docs: https://developers.zoom.us/docs/video-sdk/ios/
- API reference: https://marketplacefront.zoom.us/sdk/custom/ios/annotated.html
