# iOS Environment Variables

| Variable | Required | Used for | Where to find |
| --- | --- | --- | --- |
| `ZOOM_VIDEO_SDK_KEY` | Yes | Identifying the Video SDK app (key half of the key/secret credential pair) | Zoom Marketplace -> Video SDK app -> App Credentials |
| `ZOOM_VIDEO_SDK_SECRET` | Yes (server only) | Signing the Video SDK token (JWT) | Zoom Marketplace -> Video SDK app -> App Credentials |
| `VIDEO_SDK_TOKEN_ENDPOINT` | Yes | Endpoint the iOS app calls to fetch a token | Your backend config |
| `VIDEO_SDK_SESSION_NAME` | Runtime | Session/topic identifier | Generated by the application workflow |
| `VIDEO_SDK_USER_NAME` | Runtime | User's display name in the session | Derived from the app user's identity/profile |
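
One way to keep the secret out of the iOS app is to validate the required variables in two groups: values that stay on the server and values the app may receive. This is a minimal sketch, assuming a Python backend or build script. The `require` and `load_config` helpers are hypothetical, and keeping `ZOOM_VIDEO_SDK_KEY` on the server next to the secret is an assumption (the table marks only the secret as server only).

```python
import os
from typing import Dict, Mapping, Optional, Sequence

# Assumption: the key stays on the server alongside the secret.
SERVER_VARS = ("ZOOM_VIDEO_SDK_KEY", "ZOOM_VIDEO_SDK_SECRET")
# Values the iOS app may receive; the secret must never be listed here.
CLIENT_VARS = ("VIDEO_SDK_TOKEN_ENDPOINT",)


def require(names: Sequence[str], env: Mapping[str, str]) -> Dict[str, str]:
    """Hypothetical helper: return the named values, failing if any is unset or empty."""
    missing = [name for name in names if not env.get(name)]
    if missing:
        raise RuntimeError("Missing required variables: " + ", ".join(missing))
    return {name: env[name] for name in names}


def load_config(env: Optional[Mapping[str, str]] = None) -> Dict[str, Dict[str, str]]:
    """Hypothetical helper: split required variables into server and client groups."""
    source = os.environ if env is None else env
    return {
        "server": require(SERVER_VARS, source),
        "client": require(CLIENT_VARS, source),
    }
```

The `Runtime` rows are left out because their values are produced per session or per user rather than at startup.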

## Runtime-only values

- `VIDEO_SDK_TOKEN` is generated on the backend and sent to the app, which uses it to join the session.
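
The backend step might look like this minimal sketch, which signs a JWT from the key, the secret, and the session name using only the Python standard library. The HS256 algorithm, the claim names (`app_key`, `tpc`, `role_type`, `version`), the role values, and the two-hour lifetime are assumptions to check against Zoom's current Video SDK authorization docs. The function names are hypothetical.

```python
import base64
import hashlib
import hmac
import json
import time
from typing import Optional


def b64url(data: bytes) -> str:
    """Base64url-encode without padding, as JWT segments require."""
    return base64.urlsafe_b64encode(data).rstrip(b"=").decode("ascii")


def sign_video_sdk_token(
    key: str,           # ZOOM_VIDEO_SDK_KEY
    secret: str,        # ZOOM_VIDEO_SDK_SECRET (server only)
    session_name: str,  # VIDEO_SDK_SESSION_NAME
    role_type: int = 0,  # Assumption: 0 = participant, 1 = host
    now: Optional[int] = None,
) -> str:
    """Hypothetical helper: build a value for VIDEO_SDK_TOKEN."""
    issued_at = int(time.time()) if now is None else now
    header = {"alg": "HS256", "typ": "JWT"}  # Assumption: HS256 signing
    # Assumption: claim names and lifetime; verify against Zoom's docs.
    payload = {
        "app_key": key,
        "tpc": session_name,
        "role_type": role_type,
        "version": 1,
        "iat": issued_at,
        "exp": issued_at + 2 * 60 * 60,
    }
    # The signature covers "<header>.<payload>" in their encoded form.
    signing_input = ".".join(
        b64url(json.dumps(part, separators=(",", ":")).encode("utf-8"))
        for part in (header, payload)
    )
    signature = hmac.new(
        secret.encode("utf-8"), signing_input.encode("ascii"), hashlib.sha256
    ).digest()
    return signing_input + "." + b64url(signature)
```

The handler behind `VIDEO_SDK_TOKEN_ENDPOINT` would return only the resulting string, so the app receives a short-lived token and never sees the secret.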
