# iOS Reference Map

## Docs anchors

- Integration docs: https://developers.zoom.us/docs/video-sdk/ios/
- API class index: https://marketplacefront.zoom.us/sdk/custom/ios/annotated.html

## API areas to focus on

- Session lifecycle and session context models
- Delegate callbacks for participant and media state changes
- Audio, video, and share helpers
- Chat, command channel, and advanced control surfaces
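
The first two areas usually fit together as a pattern: a context model goes into a join call, and state changes come back through a delegate. A minimal sketch, assuming hypothetical types (`DemoSessionContext`, `DemoSession`, `DemoSessionDelegate`, `StateTracker`, and all of their methods are illustrative, not Zoom Video SDK names; check the API class index for the real ones):

```swift
// All types and methods here are hypothetical stand-ins, not Zoom Video SDK API.
struct DemoSessionContext {
    let sessionName: String
    let userName: String
}

// Callbacks a session uses to report lifecycle and media state.
protocol DemoSessionDelegate: AnyObject {
    func sessionDidJoin(name: String)
    func videoStateDidChange(user: String, isOn: Bool)
    func sessionDidLeave()
}

final class DemoSession {
    // Weak reference avoids a retain cycle with the delegate's owner.
    weak var delegate: DemoSessionDelegate?
    private var context: DemoSessionContext?

    func join(_ context: DemoSessionContext) {
        self.context = context
        delegate?.sessionDidJoin(name: context.sessionName)
    }

    func setVideo(isOn: Bool) {
        // Ignore media changes unless a session is active.
        guard let context = context else { return }
        delegate?.videoStateDidChange(user: context.userName, isOn: isOn)
    }

    func leave() {
        guard context != nil else { return }
        context = nil
        delegate?.sessionDidLeave()
    }
}

// Keeps app-side state in sync using only the delegate callbacks.
final class StateTracker: DemoSessionDelegate {
    private(set) var events: [String] = []
    private(set) var videoOn: [String: Bool] = [:]

    func sessionDidJoin(name: String) {
        events.append("join:\(name)")
    }

    func videoStateDidChange(user: String, isOn: Bool) {
        videoOn[user] = isOn
        events.append("video:\(user):\(isOn)")
    }

    func sessionDidLeave() {
        videoOn.removeAll() // Drop participant state when the session ends.
        events.append("leave")
    }
}

let tracker = StateTracker()
let session = DemoSession()
session.delegate = tracker // Set before joining so no callback is missed.
session.join(DemoSessionContext(sessionName: "demo", userName: "alice"))
session.setVideo(isOn: true)
session.leave()
print(tracker.events)
```

The callbacks here fire synchronously for simplicity; a real network session should be expected to report these changes asynchronously.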

## Crawl summary

- Reference pages crawled: 324
- Docs pages crawled: 23 (22 persisted as Markdown files)
