# iOS Versioning and Compatibility

## Package evidence

- SDK package: `zoom-video-sdk-iOS-2.5.0.zip`
- Internal version file: `v2.5.0(33006)`
- Changelog: hosted externally on the developer support portal.
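
The package name and the internal version string both carry the release version, so they can be cross-checked before adopting a download. This is a minimal sketch. The patterns are inferred from this one package, and the helper names are hypothetical.

```python
import re

# Both patterns are inferred from the 2.5.0 package only.
PACKAGE_RE = re.compile(r"zoom-video-sdk-iOS-(\d+)\.(\d+)\.(\d+)\.zip")
INTERNAL_RE = re.compile(r"v(\d+)\.(\d+)\.(\d+)\((\d+)\)")


def parse_package_version(name):
    """Hypothetical helper: return (major, minor, patch) from the zip name."""
    match = PACKAGE_RE.fullmatch(name)
    if match is None:
        raise ValueError(f"unrecognized package name: {name!r}")
    return tuple(int(part) for part in match.groups())


def parse_internal_version(text):
    """Hypothetical helper: return ((major, minor, patch), parenthesized number)."""
    match = INTERNAL_RE.fullmatch(text.strip())
    if match is None:
        raise ValueError(f"unrecognized version string: {text!r}")
    major, minor, patch, suffix = (int(part) for part in match.groups())
    return (major, minor, patch), suffix


def versions_match(package_name, internal_text):
    """Hypothetical helper: True when both strings name the same release."""
    version, _suffix = parse_internal_version(internal_text)
    return parse_package_version(package_name) == version


if __name__ == "__main__":
    # prints True
    print(versions_match("zoom-video-sdk-iOS-2.5.0.zip", "v2.5.0(33006)"))
```

The parsers raise on unknown formats, so a naming change in a later release fails loudly instead of passing unnoticed.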

## Compatibility notes

- Keep the iOS SDK and the backend token claims aligned to the same release train.
- Recheck the Swift/Objective-C bridge and framework embedding settings on every upgrade.
- When moving between minor or major versions, audit your code for APIs that the iOS reference marks as deprecated.
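
The deprecation audit can be partly automated with a plain text search. This is a minimal sketch, assuming versions are `(major, minor, patch)` tuples and that you copy deprecated identifiers from the iOS reference into a list by hand. The helper names and the file extension set are assumptions, not part of the SDK.

```python
import re
from pathlib import Path

# Assumption: app sources use these Swift and Objective-C extensions.
SOURCE_SUFFIXES = {".swift", ".m", ".mm", ".h"}


def needs_audit(old, new):
    """Hypothetical helper: True when the major or minor version changes."""
    return old[:2] != new[:2]


def find_deprecated(root, symbols):
    """Hypothetical helper: list (path, line number, symbol) for each hit.

    Assumption: `symbols` holds plain identifiers copied by hand from the
    iOS reference.
    """
    if not symbols:
        return []
    # Word boundaries avoid matching a symbol inside a longer identifier.
    alternatives = "|".join(re.escape(symbol) for symbol in symbols)
    pattern = re.compile(rf"\b({alternatives})\b")

    hits = []
    for path in sorted(Path(root).rglob("*")):
        if path.suffix not in SOURCE_SUFFIXES or not path.is_file():
            continue
        text = path.read_text(encoding="utf-8", errors="replace")
        for number, line in enumerate(text.splitlines(), start=1):
            for match in pattern.finditer(line):
                hits.append((str(path), number, match.group(1)))
    return hits
```

A text search also matches comments and same-named symbols from other libraries, so treat the hits as a review list and compare them with the compiler's deprecation warnings.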

## Contradictions or drift to watch

- Changelog content is not bundled in the package; release details must be checked externally.
- The copyright footer differs across packages (the iOS bundle includes 2025).
