# iOS High-Level Scenarios

## 1. Concierge mobile sessions

- Branded iOS consultation rooms with role-based controls.
- Clear, responsive UX during reconnects and network transitions (for example, Wi-Fi to cellular).
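
One way to keep reconnect UX predictable is to drive it from a small state machine. This is a minimal sketch under stated assumptions: `ConnectionState`, `ConnectionEvent`, `ReconnectPolicy`, the retry limits, and the banner text are all hypothetical app-layer names and values, not SDK APIs.

```swift
// Hypothetical app-layer types; these are not Video SDK APIs.
enum ConnectionState: Equatable {
    case connected
    case reconnecting(attempt: Int)
    case failed
}

enum ConnectionEvent {
    case networkLost
    case retryFailed
    case rejoined
}

struct ReconnectPolicy {
    // Assumed limits; tune them for the product.
    var maxAttempts = 5
    var baseDelay = 1.0   // seconds
    var maxDelay = 16.0   // seconds

    /// Returns the state that follows `state` after `event`.
    func next(_ state: ConnectionState, on event: ConnectionEvent) -> ConnectionState {
        switch (state, event) {
        case (_, .rejoined):
            return .connected
        case (.connected, .networkLost):
            return .reconnecting(attempt: 1)
        case (.reconnecting(let attempt), .retryFailed):
            if attempt < maxAttempts {
                return .reconnecting(attempt: attempt + 1)
            }
            return .failed
        default:
            // Ignore events that do not apply, such as a repeated network loss.
            return state
        }
    }

    /// Exponential backoff capped at `maxDelay`.
    func delay(forAttempt attempt: Int) -> Double {
        let exponent = min(max(attempt - 1, 0), 30)  // clamp the shift amount
        return min(baseDelay * Double(1 << exponent), maxDelay)
    }

    /// Text for a status banner, or nil when no banner is needed.
    func banner(for state: ConnectionState) -> String? {
        switch state {
        case .connected:
            return nil
        case .reconnecting(let attempt):
            return "Reconnecting (\(attempt)/\(maxAttempts))"
        case .failed:
            return "Connection lost. Tap to rejoin."
        }
    }
}
```

If the SDK already retries on its own, the backoff helper can be dropped and the state machine used only to drive the banner.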

## 2. Premium creator rooms

- Host and moderator controls, audience visibility rules, and a hand-raise queue.
- Event-driven participant list and speaker highlights.
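
The participant list, speaker highlight, and hand-raise queue can share one state value that only changes in response to events. The sketch below assumes the app maps SDK callbacks onto its own events; `Role`, `RoomEvent`, `RoomState`, and string user IDs are hypothetical, as is the rule that only hosts and moderators promote.

```swift
// Hypothetical app-layer types; these are not Video SDK APIs.
enum Role {
    case host, moderator, audience
}

enum RoomEvent {
    case joined(String)
    case left(String)
    case activeSpeakerChanged(String)
    case handRaised(String)
    case handLowered(String)
}

struct RoomState {
    private(set) var participants: [String] = []
    private(set) var activeSpeaker: String?
    private(set) var handQueue: [String] = []  // first in, first out

    mutating func apply(_ event: RoomEvent) {
        switch event {
        case .joined(let id):
            if !participants.contains(id) { participants.append(id) }
        case .left(let id):
            // Remove every trace of the user so the UI shows no stale rows.
            participants.removeAll { $0 == id }
            handQueue.removeAll { $0 == id }
            if activeSpeaker == id { activeSpeaker = nil }
        case .activeSpeakerChanged(let id):
            if participants.contains(id) { activeSpeaker = id }
        case .handRaised(let id):
            // Ignore unknown users and duplicate raises.
            if participants.contains(id), !handQueue.contains(id) {
                handQueue.append(id)
            }
        case .handLowered(let id):
            handQueue.removeAll { $0 == id }
        }
    }

    /// Assumed rule: only hosts and moderators may take the next raised hand.
    mutating func promoteNext(by role: Role) -> String? {
        guard role != .audience, !handQueue.isEmpty else { return nil }
        return handQueue.removeFirst()
    }
}
```

Rendering views from this single value keeps the list, the highlight, and the queue consistent when a participant leaves.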

## 3. Mobile field diagnostics

- Real-time camera streams to an expert reviewer.
- Optional metadata tagging on key media events.
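
Optional tagging can be modeled as a small log that records each event as an offset from the session start. This is a sketch only: `MediaEventTag`, `MediaEventLog`, the event kinds, and the JSON export format are hypothetical choices, not SDK features.

```swift
import Foundation

// Hypothetical app-layer types; these are not Video SDK APIs.
struct MediaEventTag: Codable, Equatable {
    // Assumed set of key media events.
    enum Kind: String, Codable {
        case videoStarted, cameraSwitched, snapshotTaken, videoStopped
    }

    let kind: Kind
    let offsetSeconds: TimeInterval  // time since the session started
    let metadata: [String: String]
}

struct MediaEventLog {
    let sessionStart: Date
    var taggingEnabled: Bool
    private(set) var tags: [MediaEventTag] = []

    init(sessionStart: Date, taggingEnabled: Bool) {
        self.sessionStart = sessionStart
        self.taggingEnabled = taggingEnabled
    }

    /// Appends a tag, or does nothing when tagging is turned off.
    mutating func record(_ kind: MediaEventTag.Kind,
                         at date: Date,
                         metadata: [String: String] = [:]) {
        guard taggingEnabled else { return }
        let offset = date.timeIntervalSince(sessionStart)
        tags.append(MediaEventTag(kind: kind, offsetSeconds: offset, metadata: metadata))
    }

    /// Encodes the tags as JSON with sorted keys for stable output.
    func exportJSON() throws -> Data {
        let encoder = JSONEncoder()
        encoder.outputFormatting = [.sortedKeys]
        return try encoder.encode(tags)
    }
}
```

Offsets avoid depending on the technician's and the reviewer's devices having matching clocks.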

## 4. iOS-first support escalation

- In-app transition from text support to live video.
- Case context that persists across session state changes.
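
Case context can survive the move from text to video if it is stored outside the session object and saved on every phase change. A minimal sketch, assuming hypothetical `SupportCase` and `CaseStore` types, a hypothetical phase list, one JSON file per case, and case IDs that are safe to use as file names:

```swift
import Foundation

// Hypothetical app-layer types; these are not Video SDK APIs.
struct SupportCase: Codable, Equatable {
    // Assumed escalation phases.
    enum Phase: String, Codable {
        case textChat, joiningVideo, inVideo, videoEnded
    }

    let caseID: String  // assumed to be safe as a file name
    var summary: String
    var phase: Phase
}

struct CaseStore {
    let directory: URL  // assumed to exist already

    private func fileURL(for caseID: String) -> URL {
        directory.appendingPathComponent("\(caseID).json")
    }

    /// Writes atomically so an interrupted save does not leave a partial file.
    func save(_ supportCase: SupportCase) throws {
        let data = try JSONEncoder().encode(supportCase)
        try data.write(to: fileURL(for: supportCase.caseID), options: .atomic)
    }

    func load(caseID: String) throws -> SupportCase {
        let data = try Data(contentsOf: fileURL(for: caseID))
        return try JSONDecoder().decode(SupportCase.self, from: data)
    }

    /// Changes only the phase, saves the case, and returns the updated copy.
    func transition(_ supportCase: SupportCase,
                    to phase: SupportCase.Phase) throws -> SupportCase {
        var updated = supportCase
        updated.phase = phase
        try save(updated)
        return updated
    }
}
```

After a relaunch or a failed join, the app can load the case and use the saved phase to decide which screen to show. Sensitive case data would likely need file protection or server-side storage in addition to this.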

## 5. Training cohorts

- Session templates for cohort classes and facilitator controls.
- Multi-scene layout handling with predictable lifecycle cleanup.
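
Predictable cleanup can be approached by registering an undo action next to each setup step and running those actions per scene. This sketch assumes each scene has a stable string ID; `SceneCleanupRegistry` is a hypothetical helper, not an SDK or UIKit type.

```swift
// Hypothetical helper; not part of the Video SDK or UIKit.
// Assumes all calls happen on one thread, such as the main thread.
final class SceneCleanupRegistry {
    private var actions: [String: [() -> Void]] = [:]

    /// Stores a cleanup action, such as detaching a video view.
    func register(sceneID: String, cleanup: @escaping () -> Void) {
        actions[sceneID, default: []].append(cleanup)
    }

    /// Runs the scene's actions once, in reverse order of registration.
    func tearDown(sceneID: String) {
        // Removing the entry first makes a repeated call a no-op.
        guard let pending = actions.removeValue(forKey: sceneID) else { return }
        for cleanup in pending.reversed() {
            cleanup()
        }
    }

    /// Tears down all remaining scenes in sorted ID order.
    func tearDownAll() {
        for sceneID in actions.keys.sorted() {
            tearDown(sceneID: sceneID)
        }
    }
}
```

If the scenes are UIKit scenes, `tearDown(sceneID:)` could be called from `sceneDidDisconnect(_:)` with the scene session's `persistentIdentifier`, and `tearDownAll()` when the class session ends.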
