# iOS Common Issues

## Join fails with token/auth error

- Validate the token's issuer and expiry, and confirm it was signed with the secret that pairs with your Video SDK key.
- Ensure the backend and the app use credentials from the same environment and project.
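
The token checks above can be scripted on the backend side. This is a minimal sketch, assuming the token is an HS256-signed JWT that carries the SDK key in an `app_key` claim and its expiry in `exp`; verify those claim names against the current Video SDK docs. `diagnose_token` and its parameters are hypothetical names.

```python
import base64
import hashlib
import hmac
import json
import time


def _b64url_decode(segment):
    # JWT segments omit base64 padding, so restore it before decoding.
    return base64.urlsafe_b64decode(segment + "=" * (-len(segment) % 4))


def diagnose_token(token, expected_key, secret, now=None):
    """Hypothetical helper: return a list of problems found in the token."""
    header_b64, payload_b64, signature_b64 = token.split(".")
    claims = json.loads(_b64url_decode(payload_b64))
    now = time.time() if now is None else now
    problems = []

    # Assumption: the SDK key is stored in the "app_key" claim.
    if claims.get("app_key") != expected_key:
        problems.append("key mismatch")

    # A missing "exp" claim is treated as already expired.
    if claims.get("exp", 0) <= now:
        problems.append("expired")

    # Assumption: HS256. Recompute the signature to confirm key/secret pairing.
    signing_input = f"{header_b64}.{payload_b64}".encode()
    digest = hmac.new(secret.encode(), signing_input, hashlib.sha256).digest()
    if not hmac.compare_digest(digest, _b64url_decode(signature_b64)):
        problems.append("bad signature")

    return problems
```

Run this where the secret already lives (the backend), never inside the app. A `key mismatch` or `bad signature` result often points to credentials from different environments.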

## Media controls appear stuck

- Verify that delegate callbacks arrive in the order your UI expects, including across app state transitions.
- Confirm the user accepted the camera and microphone permission prompts.
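
One way to check sequencing is to log each UI action, permission result, and delegate callback, then replay the log offline. This is a minimal sketch, assuming your app writes `(kind, device)` pairs; the event names and `find_stuck_controls` are hypothetical labels, not SDK callback names.

```python
def find_stuck_controls(events):
    """Hypothetical helper: replay (kind, device) log entries and list findings."""
    joined = False
    granted = set()   # devices the user has granted permission for
    pending = set()   # toggles still waiting for a status callback
    findings = []

    # Assumption: these event names are written by the app's own logging.
    for kind, device in events:
        if kind == "joined":
            joined = True
        elif kind == "permission_granted":
            granted.add(device)
        elif kind == "toggle_requested":
            if not joined:
                findings.append(f"{device}: toggled before join callback")
            if device not in granted:
                findings.append(f"{device}: toggled without permission")
            pending.add(device)
        elif kind == "status_changed":
            pending.discard(device)

    # Anything still pending never received a confirming callback.
    findings.extend(f"{d}: no status callback" for d in sorted(pending))
    return findings


sample_log = [
    ("joined", None),
    ("permission_granted", "mic"),
    ("toggle_requested", "mic"),
    ("status_changed", "mic"),
    ("toggle_requested", "camera"),
]
print(find_stuck_controls(sample_log))
# ['camera: toggled without permission', 'camera: no status callback']
```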

## Participant list/video tiles desync

- Rebuild the UI from delegate events instead of relying only on cached arrays.
- Resync the participant list and video tiles after a reconnect and after foreground/background transitions.
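
The event-driven approach can be sketched as a small reducer that derives the roster from events. It assumes the app can fetch a full participant list after a reconnect or return to foreground and log it as a `snapshot`; the event names and `rebuild_roster` are hypothetical, and the same logic would sit in your app's delegate handlers.

```python
def rebuild_roster(events):
    """Hypothetical helper: derive the ordered participant list from events."""
    roster = {}  # dict keys keep insertion order and prevent duplicates

    # Assumption: each event is (kind, user_ids) as logged by the app.
    for kind, user_ids in events:
        if kind == "join":
            for uid in user_ids:
                roster.setdefault(uid, None)
        elif kind == "leave":
            for uid in user_ids:
                roster.pop(uid, None)
        elif kind == "snapshot":
            # After reconnect/foreground, discard cached state entirely.
            roster = dict.fromkeys(user_ids)

    return list(roster)


sample_events = [
    ("join", ["a", "b"]),
    ("snapshot", ["b", "c"]),  # "a" left and "c" joined while disconnected
    ("join", ["c", "d"]),      # the duplicate join for "c" is ignored
    ("leave", ["b"]),
]
print(rebuild_roster(sample_events))
# ['c', 'd']
```

Replacing the roster on a snapshot, rather than merging into it, removes tiles for participants whose leave events were missed.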

## Build/runtime binary issues

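- Confirm the SDK frameworks are embedded in the app target and code-signed.
- Check that the frameworks include the architecture slices you build for (device and simulator) and that your deployment target meets the SDK's minimum.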
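
To see which slices are available, you can read the bundle's metadata. This is a minimal sketch, assuming the SDK is distributed as an `.xcframework` whose top-level `Info.plist` lists its slices under `AvailableLibraries`; `supports_target` is a hypothetical helper, and the sample plist is illustrative only. It does not check signing or the deployment target.

```python
import plistlib


def supports_target(plist_bytes, arch, simulator):
    """Hypothetical helper: report whether an iOS slice covers arch and variant."""
    info = plistlib.loads(plist_bytes)

    # Assumption: standard XCFramework Info.plist layout.
    for lib in info.get("AvailableLibraries", []):
        if lib.get("SupportedPlatform") != "ios":
            continue
        # Device slices omit SupportedPlatformVariant; simulator slices set it.
        wanted_variant = "simulator" if simulator else None
        if lib.get("SupportedPlatformVariant") != wanted_variant:
            continue
        if arch in lib.get("SupportedArchitectures", []):
            return True
    return False


# Illustrative plist: an arm64 device slice and an x86_64-only simulator slice.
sample_plist = plistlib.dumps({
    "AvailableLibraries": [
        {"SupportedPlatform": "ios", "SupportedArchitectures": ["arm64"]},
        {
            "SupportedPlatform": "ios",
            "SupportedPlatformVariant": "simulator",
            "SupportedArchitectures": ["x86_64"],
        },
    ]
})
print(supports_target(sample_plist, "arm64", simulator=True))
# False
```

An `arm64` device slice does not satisfy an `arm64` simulator build, so the platform variant has to match as well as the architecture.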
