# Video SDK Linux 5-Minute Preflight Runbook

Run these checks before starting a deep debugging session.

## Skill Doc Standard Note

- Skill entrypoint is `SKILL.md`.
- This runbook is an operational convention (recommended), not a required skill file.
- SDK/API names can change between versions; validate current names against the official docs and `raw-docs/` before release.

## 1) Confirm Integration Surface

- Confirm this is a Video SDK custom session flow for Linux (not Meeting SDK).
- Verify that UI and app state are driven by session events, not by Meeting SDK semantics.
- If the native SDK is wrapped in a JS layer, check that state stays in sync across the JS/native bridge.

## 2) Confirm Required Credentials

- Video SDK app credentials (SDK Key/Secret) are stored server-side.
- The session JWT is generated by the backend.
- Session fields (`sessionName`, `userName`, role type) are resolved before join.

## 3) Confirm Lifecycle Order

1. Initialize the SDK client/context and register event listeners.
2. Fetch the session token from the backend.
3. Join the session and establish media streams.
4. Handle participant, media, and control events while the session is active.
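
One way to catch ordering bugs early is a small guard that fails loudly when a startup step runs out of sequence. This is a sketch: `LifecycleGuard` and the step names are hypothetical labels for steps 1 to 3, not SDK calls.

```python
class LifecycleGuard:
    """Hypothetical helper: enforce the startup order of a session."""

    # ASSUMPTION: app-defined labels, not SDK function names.
    STEPS = (
        "init_sdk",
        "register_listeners",
        "fetch_token",
        "join_session",
        "start_media",
    )

    def __init__(self):
        self._done = 0  # number of steps accepted so far

    def enter(self, step):
        """Accept `step` only if it is the next one in STEPS."""
        if self.active:
            raise RuntimeError(f"unexpected {step!r}: startup already finished")
        expected = self.STEPS[self._done]
        if step != expected:
            raise RuntimeError(f"expected {expected!r}, got {step!r}")
        self._done += 1

    @property
    def active(self):
        """True once every startup step has been accepted."""
        return self._done == len(self.STEPS)
```

Calling `enter("join_session")` before `enter("register_listeners")` raises immediately, which is easier to trace than callbacks that never arrive.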

## 4) Confirm Event/State Handling

- Key participant state by user and session IDs.
- Reconcile subscribe/unsubscribe transitions for video, audio, and share streams.
- Handle reconnect and device-change events as explicit state transitions.
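
These rules can be sketched as a small state store that diffs published streams against current subscriptions. The class and the event names are the example's own; map real SDK callbacks onto them.

```python
class SessionState:
    """Hypothetical store keyed by (session_id, user_id)."""

    def __init__(self):
        self.published = {}           # key -> set of stream kinds being sent
        self.subscribed = set()       # (session_id, user_id, kind) tuples
        self.reconnected = False      # set after a reconnect
        self.restart_capture = False  # set when a local device changes

    def apply(self, event, key=None, kind=None):
        # Event names are app-defined, not SDK callback names.
        if event == "user_joined":
            self.published.setdefault(key, set())
        elif event == "user_left":
            self.published.pop(key, None)
        elif event == "stream_on":
            self.published.setdefault(key, set()).add(kind)
        elif event == "stream_off":
            self.published.get(key, set()).discard(kind)
        elif event == "reconnected":
            self.reconnected = True
        elif event == "device_changed":
            self.restart_capture = True
        else:
            raise ValueError(f"unhandled event: {event}")

    def plan(self):
        """Return (to_subscribe, to_unsubscribe) without changing state."""
        wanted = {
            (session_id, user_id, kind)
            for (session_id, user_id), kinds in self.published.items()
            for kind in kinds
        }
        return sorted(wanted - self.subscribed), sorted(self.subscribed - wanted)
```

Updating `subscribed` only after the matching SDK call succeeds means a failed call shows up again in the next `plan()`.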

## 5) Confirm Cleanup + Upgrade Posture

- Leave or end the session and release helper/client resources.
- Remove listeners to avoid duplicate callbacks on rejoin.
- Re-check SDK version compatibility before deploying updates.
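
A minimal sketch of paired setup and teardown, so cleanup runs even when the session body fails. `session_scope`, `FakeClient`, and its methods are hypothetical stand-ins for an app's own SDK adapter.

```python
from contextlib import ExitStack, contextmanager


class FakeClient:
    """Hypothetical stand-in that records calls instead of using the SDK."""

    def __init__(self):
        self.listeners = []
        self.calls = []

    def add_listener(self, listener):
        self.listeners.append(listener)
        self.calls.append("add_listener")

    def remove_listener(self, listener):
        self.listeners.remove(listener)
        self.calls.append("remove_listener")

    def join(self, token):
        self.calls.append("join")

    def leave(self):
        self.calls.append("leave")


@contextmanager
def session_scope(client, listener, token):
    """Register each undo action right after its setup step succeeds."""
    with ExitStack() as stack:
        client.add_listener(listener)
        stack.callback(client.remove_listener, listener)
        client.join(token)
        stack.callback(client.leave)
        yield client
    # ExitStack unwinds in reverse order: leave first, then remove the listener.
```

If leaving is asynchronous in your SDK version, wait for the leave callback before removing the listener.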

## 6) Quick Probes

- Token issuance and join succeed end-to-end at least once.
- Audio/video publish and subscribe operations complete with the expected callbacks.
- Leave/rejoin works without leaking listeners or stream state.
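
The leave/rejoin probe can be sketched as a loop that compares resource counts against a baseline. `probe_rejoin` and its two callables are hypothetical; the app is assumed to be able to run one join/leave cycle and report its own counts.

```python
def probe_rejoin(run_cycle, snapshot, cycles=3):
    """Hypothetical probe: report counts that stay above the baseline.

    run_cycle: performs one full join + leave (assumed to block until done).
    snapshot:  returns a dict such as {"listeners": 0, "streams": 0}.
    Returns a list of (cycle_number, resource_name, count) tuples.
    """
    baseline = dict(snapshot())  # copy, in case snapshot returns a live dict
    leaks = []
    for cycle in range(1, cycles + 1):
        run_cycle()
        for name, count in snapshot().items():
            if count > baseline.get(name, 0):
                leaks.append((cycle, name, count))
    return leaks
```

An empty result means no tracked count grew; a count that rises by one per cycle usually points to a missing removal on leave.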

## 7) Fast Decision Tree

- Join fails immediately -> invalid or expired token, or session field mismatch.
- Media state is stuck -> listener binding/order issue, or permission/device problem.
- Behavior is inconsistent after an update -> wrapper/native SDK version mismatch.
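
For the first branch, a rough local check can decode the token payload and compare it with the join inputs. This sketch does not verify the signature; `diagnose_join_failure` is hypothetical, and the `tpc` claim holding the session name is an assumption to confirm in the current auth docs.

```python
import base64
import json
import time


def diagnose_join_failure(token, session_name, now=None):
    """Hypothetical triage helper: list likely token problems (no signature check)."""
    now = time.time() if now is None else now
    parts = token.split(".")
    if len(parts) != 3:
        return ["malformed token"]
    try:
        padded = parts[1] + "=" * (-len(parts[1]) % 4)  # restore base64 padding
        claims = json.loads(base64.urlsafe_b64decode(padded))
    except ValueError:  # covers base64, text decoding, and JSON errors
        return ["malformed token"]
    if not isinstance(claims, dict):
        return ["malformed token"]

    findings = []
    if claims.get("exp", 0) <= now:
        findings.append("token expired or missing exp")
    if claims.get("iat", 0) > now:
        findings.append("iat in the future (check clock skew)")
    # ASSUMPTION: the session name is carried in the "tpc" claim.
    if claims.get("tpc") != session_name:
        findings.append("session name mismatch")
    return findings
```

An empty list does not prove the token is valid; a token signed with the wrong secret still passes these checks.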

## 8) Source Checkpoints

### Official docs

- https://developers.zoom.us/docs/video-sdk/linux/
- https://marketplacefront.zoom.us/sdk/custom/linux/

### Raw docs in repo

- `raw-docs/developers.zoom.us/docs/video-sdk/linux/`
- `raw-docs/marketplacefront.zoom.us/sdk/video-sdk/linux/`
