---
name: video-sdk/linux
description: "Zoom Video SDK for Linux - C++ headless bots, raw audio/video capture/injection, Qt/GTK integration, Docker support"
user-invocable: false
triggers:
- linux video sdk
- zoom linux
- raw data linux
- qt zoom
- gtk zoom
- virtual audio linux
---

# Zoom Video SDK - Linux Development

Expert guidance for developing with the Zoom Video SDK on Linux. Build headless bots, raw media capture/injection applications, and custom UI integrations with Qt/GTK.

- **Official Documentation**: https://developers.zoom.us/docs/video-sdk/linux/
- **API Reference**: https://marketplacefront.zoom.us/sdk/custom/linux/
- **Sample Repository**: https://github.com/zoom/videosdk-linux-raw-recording-sample

## Quick Links

**New to Video SDK? Follow this path:**

1. **[SDK Architecture Pattern](concepts/sdk-architecture-pattern.md)** - Universal 3-step pattern for ANY feature
2. **[Session Join Pattern](examples/session-join-pattern.md)** - Complete working code to join a session
3. **[Raw Data vs Canvas](concepts/raw-data-vs-canvas.md)** - **CRITICAL**: Linux has NO Canvas API - raw data ONLY
4. **[Raw Video Capture](examples/raw-video-capture.md)** - Capture and process YUV420 frames

**Reference:**
- **[Singleton Hierarchy](concepts/singleton-hierarchy.md)** - 5-level SDK navigation map
- **[API Reference](references/linux-reference.md)** - Complete API documentation
- **[Qt/GTK Integration](examples/qt-gtk-integration.md)** - UI framework patterns
- **[Troubleshooting](troubleshooting/common-issues.md)** - Quick diagnostics
- **[SKILL.md](SKILL.md)** - Complete documentation navigation

**Having issues?**
- PulseAudio setup → [PulseAudio Guide](troubleshooting/pulseaudio-setup.md)
- Qt dependencies → [Qt Dependencies](troubleshooting/qt-dependencies.md)
- Build errors → [Build Errors Guide](troubleshooting/build-errors.md)

## Key Differences from Windows/macOS

| Feature | Linux | Windows/macOS |
|---------|-------|-------------|
| **Canvas API** | ❌ Not available | ✅ Available |
| **Raw Data Pipe** | ✅ **ONLY option** | ✅ Available |
| **UI Integration** | Qt, GTK, SDL2, OpenGL | Win32/WinForms/WPF, Cocoa |
| **Headless Support** | ✅ Excellent (Docker) | Limited |
| **Audio** | PulseAudio required | Native |
| **Virtual Devices** | ✅ Required for headless | Optional |

## SDK Overview

The Zoom Video SDK for Linux is a C++ library optimized for:
- **Headless Bots**: Docker/WSL support, no display required
- **Raw Data Access**: Capture YUV420 video, PCM audio
- **Raw Data Injection**: Virtual camera/mic for custom media
- **Screen Sharing**: Capture or inject share data
- **Cloud Recording**: Record sessions to Zoom cloud
- **Live Streaming**: Stream to RTMP endpoints
- **Live Transcription**: Real-time speech-to-text
- **Qt/GTK Integration**: Full UI framework support
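
Raw data is uncompressed, so it helps to size buffers and disk usage before capturing anything. This is a minimal sketch, assuming tightly packed I420 (planar YUV420) frames and 16-bit PCM samples; both helper names are hypothetical and are not part of the SDK.

```cpp
#include <cassert>
#include <cstddef>

// Hypothetical helper. Assumes tightly packed I420 with no row padding:
// one full-size Y plane plus U and V planes at half width and half height.
std::size_t i420FrameBytes(std::size_t width, std::size_t height) {
    const std::size_t luma = width * height;
    // Round up so odd dimensions still get a chroma sample for the last row/column.
    const std::size_t chroma = ((width + 1) / 2) * ((height + 1) / 2);
    return luma + 2 * chroma;
}

// Hypothetical helper. Assumes 16-bit (2-byte) interleaved PCM samples.
std::size_t pcm16ChunkBytes(std::size_t sampleRate, std::size_t channels,
                            std::size_t durationMs) {
    assert(channels > 0);
    const std::size_t samplesPerChannel = sampleRate * durationMs / 1000;
    return samplesPerChannel * channels * 2;
}
```

Under these assumptions a 1280x720 frame takes 1,382,400 bytes (about 41 MB/s at 30 fps), while 10 ms of 32 kHz mono audio takes 640 bytes.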

## Prerequisites

### System Requirements

- **OS**: Ubuntu 20.04+, Debian 11+, or compatible
- **Architecture**: x64 (recommended), ARM64
- **Compiler**: GCC 9+, Clang 10+
- **CMake**: 3.14 or later
- **Qt5**: Bundled with SDK (do NOT install system Qt5)

### Dependencies

```bash
sudo apt update
sudo apt install -y build-essential gcc cmake libglib2.0-dev liblzma-dev \
    libxcb-image0 libxcb-keysyms1 libxcb-xfixes0 libxcb-xkb1 libxcb-shape0 \
    libxcb-shm0 libxcb-randr0 libxcb-xtest0 libgbm1 libxtst6 libgl1 libnss3 \
    libasound2 libpulse0

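# PulseAudio daemon (required for raw audio; install it on headless hosts)
sudo apt install -y pulseaudio

# PulseAudio configuration (CRITICAL for audio)
# Note: the first echo overwrites any existing zoomus.conf
mkdir -p ~/.config
echo "[General]" > ~/.config/zoomus.conf
echo "system.audio.type=default" >> ~/.config/zoomus.conf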

# Log directory
mkdir -p ~/.zoom/logs
```

## Quick Start

```cpp
#include "zoom_video_sdk_api.h"
#include "zoom_video_sdk_interface.h"
#include "zoom_video_sdk_delegate_interface.h"

USING_ZOOM_VIDEO_SDK_NAMESPACE

// 1. Create SDK
IZoomVideoSDK* sdk = CreateZoomVideoSDKObj();

// 2. Initialize
ZoomVideoSDKInitParams init_params;
init_params.domain = "https://zoom.us";
init_params.enableLog = true;
init_params.logFilePrefix = "bot";
init_params.videoRawDataMemoryMode = ZoomVideoSDKRawDataMemoryModeHeap;
init_params.shareRawDataMemoryMode = ZoomVideoSDKRawDataMemoryModeHeap;
init_params.audioRawDataMemoryMode = ZoomVideoSDKRawDataMemoryModeHeap;

sdk->initialize(init_params);

// 3. Add delegate
sdk->addListener(myDelegate);

// 4. Join session
ZoomVideoSDKSessionContext ctx;
ctx.sessionName = "my-session";
ctx.userName = "Linux Bot";
ctx.token = "jwt-token";
ctx.audioOption.connect = true;
ctx.audioOption.mute = false;
ctx.videoOption.localVideoOn = false;

// For headless: Virtual audio speaker
ctx.virtualAudioSpeaker = new VirtualSpeaker();

IZoomVideoSDKSession* session = sdk->joinSession(ctx);
```

See **[Session Join Pattern](examples/session-join-pattern.md)** for complete code.

## Key Features

| Feature | Linux Support | Guide |
|---------|---------------|-------|
| **Session Management** | ✅ Full | [Session Join](examples/session-join-pattern.md) |
| **Raw Video (YUV420)** | ✅ ONLY rendering option | [Raw Video](examples/raw-video-capture.md) |
| **Raw Audio (PCM)** | ✅ Full | [Raw Audio](examples/raw-audio-capture.md) |
| **Virtual Camera/Mic** | ✅ Full | [Virtual Devices](examples/virtual-audio-video.md) |
| **Cloud Recording** | ✅ Full | [Recording](examples/cloud-recording.md) |
| **Live Streaming** | ✅ Full | [Live Stream](examples/live-streaming.md) |
| **Live Transcription** | ✅ Full | [Transcription](examples/transcription.md) |
| **Command Channel** | ✅ Full | [Commands](examples/command-channel.md) |
| **Chat** | ✅ Full | [Chat](examples/chat.md) |
| **Qt Integration** | ✅ Recommended | [Qt/GTK](examples/qt-gtk-integration.md) |
| **GTK Integration** | ✅ Supported | [Qt/GTK](examples/qt-gtk-integration.md) |
| **Docker/Headless** | ✅ Excellent | [Virtual Devices](examples/virtual-audio-video.md) |

## Critical Gotchas

### ⚠️ CRITICAL #1: No Canvas API on Linux

**Problem**: Unlike the Windows and macOS SDKs, the Linux SDK does NOT provide a Canvas API.

**Solution**: You MUST use the Raw Data Pipe and implement your own rendering.

See: **[Raw Data vs Canvas](concepts/raw-data-vs-canvas.md)**
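
Rendering yourself usually means turning each YUV420 frame into a pixel format your toolkit can draw. This is a minimal CPU-side sketch, assuming tightly packed I420 planes and BT.601 limited-range color; check the actual plane layout and color range of your frames. The function names are hypothetical.

```cpp
#include <algorithm>
#include <cassert>
#include <cstddef>
#include <cstdint>
#include <vector>

// Scale a fixed-point (x256) value back down and clamp it to 0..255.
static std::uint8_t toByte(int scaled) {
    return static_cast<std::uint8_t>(std::min(255, std::max(0, scaled / 256)));
}

// Hypothetical helper: I420 planes to packed RGB24.
// Assumptions: no row padding, BT.601 limited-range coefficients.
std::vector<std::uint8_t> i420ToRgb24(const std::uint8_t* yPlane,
                                      const std::uint8_t* uPlane,
                                      const std::uint8_t* vPlane,
                                      int width, int height) {
    assert(width > 0 && height > 0);
    const int chromaWidth = (width + 1) / 2;
    std::vector<std::uint8_t> rgb(static_cast<std::size_t>(width) * height * 3);
    std::size_t out = 0;

    for (int row = 0; row < height; ++row) {
        for (int col = 0; col < width; ++col) {
            // Each U/V sample is shared by a 2x2 block of luma pixels.
            const int chromaIndex = (row / 2) * chromaWidth + col / 2;
            const int c = yPlane[row * width + col] - 16;
            const int d = uPlane[chromaIndex] - 128;
            const int e = vPlane[chromaIndex] - 128;

            rgb[out++] = toByte(298 * c + 409 * e + 128);            // R
            rgb[out++] = toByte(298 * c - 100 * d - 208 * e + 128);  // G
            rgb[out++] = toByte(298 * c + 516 * d + 128);            // B
        }
    }
    return rgb;
}
```

The resulting buffer can be wrapped in an RGB image type in Qt or GTK. For high resolutions or many participants, doing the conversion on the GPU (for example in an OpenGL shader) is usually cheaper.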

### ⚠️ CRITICAL #2: PulseAudio Required for Audio

**Problem**: The SDK requires PulseAudio for its raw audio functions.

**Solution**:
```bash
sudo apt install -y pulseaudio
mkdir -p ~/.config
echo "[General]" > ~/.config/zoomus.conf
echo "system.audio.type=default" >> ~/.config/zoomus.conf
```

See: **[PulseAudio Setup](troubleshooting/pulseaudio-setup.md)**

### ⚠️ CRITICAL #3: Qt5 Dependencies

**Problem**: The SDK requires the Qt5 libraries bundled with it, NOT the system Qt5.

**Solution**:
```bash
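# Copy the bundled Qt5 libraries from the SDK package
mkdir -p lib/zoom_video_sdk
cp -r samples/qt_libs/Qt/lib/* lib/zoom_video_sdk/

# Create unversioned symlinks (libQt5*.so -> libQt5*.so.5) for the linker
cd lib/zoom_video_sdk
for lib in libQt5*.so.5; do ln -sf "$lib" "${lib%.5}"; done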
```

See: **[Qt Dependencies](troubleshooting/qt-dependencies.md)**

### ⚠️ CRITICAL #4: Heap Memory Mode

Always use heap mode for video, share, and audio raw data, and set it before calling `initialize()`:

```cpp
init_params.videoRawDataMemoryMode = ZoomVideoSDKRawDataMemoryModeHeap;
init_params.shareRawDataMemoryMode = ZoomVideoSDKRawDataMemoryModeHeap;
init_params.audioRawDataMemoryMode = ZoomVideoSDKRawDataMemoryModeHeap;
```
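
A common reason to want heap-backed buffers is keeping a frame alive after its callback returns, for example to hand it to an encoder queue. This sketch assumes the raw data object exposes reference counting through `CanAddRef()`, `AddRef()`, and `Release()`; confirm those methods in your SDK headers. `RetainedFrame` is a hypothetical wrapper.

```cpp
#include <cassert>
#include <utility>

// Hypothetical RAII wrapper. Assumes RawData provides
// bool CanAddRef(), bool AddRef(), and Release() (verify in your SDK headers).
template <typename RawData>
class RetainedFrame {
public:
    // Takes a reference only if the buffer allows it; otherwise stays empty.
    explicit RetainedFrame(RawData* data)
        : data_((data && data->CanAddRef() && data->AddRef()) ? data : nullptr) {}

    // Drops the reference taken in the constructor, if any.
    ~RetainedFrame() {
        if (data_) data_->Release();
    }

    // Move-only, so each reference is released exactly once.
    RetainedFrame(RetainedFrame&& other) noexcept
        : data_(std::exchange(other.data_, nullptr)) {}
    RetainedFrame(const RetainedFrame&) = delete;
    RetainedFrame& operator=(const RetainedFrame&) = delete;
    RetainedFrame& operator=(RetainedFrame&&) = delete;

    explicit operator bool() const { return data_ != nullptr; }

    RawData* operator->() const {
        assert(data_ && "frame was not retained");
        return data_;
    }

private:
    RawData* data_;
};
```

If the wrapper comes back empty, copy the bytes you need inside the callback instead of storing the pointer.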

### ⚠️ CRITICAL #5: Virtual Audio for Headless

**Problem**: Docker/headless environments have no audio devices.

**Solution**: Use virtual audio speaker and mic.

```cpp
session_context.virtualAudioSpeaker = new VirtualSpeaker();
session_context.virtualAudioMic = new VirtualMic();
```

See: **[Virtual Audio/Video](examples/virtual-audio-video.md)**
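
A virtual mic has to supply audio itself, typically as small fixed-size chunks. This is a minimal sketch of the slicing step only, assuming 16-bit mono PCM and a 10 ms chunk length; `PcmChunker` is hypothetical, and the formats the SDK accepts should be checked in the API reference.

```cpp
#include <algorithm>
#include <cassert>
#include <cstddef>
#include <cstdint>
#include <utility>
#include <vector>

// Hypothetical helper: slices 16-bit mono PCM (assumed format) into
// fixed-size chunks for a virtual microphone.
class PcmChunker {
public:
    PcmChunker(std::vector<std::int16_t> pcm, int sampleRate, int chunkMs)
        : pcm_(std::move(pcm)),
          chunkSamples_(static_cast<std::size_t>(sampleRate) * chunkMs / 1000) {
        assert(chunkSamples_ > 0);
    }

    // Always returns a full chunk: leftover space, and every chunk after the
    // source is exhausted, is filled with zeros (silence).
    std::vector<std::int16_t> nextChunk() {
        std::vector<std::int16_t> chunk(chunkSamples_, 0);
        const std::size_t count = std::min(chunkSamples_, pcm_.size() - pos_);
        std::copy_n(pcm_.begin() + pos_, count, chunk.begin());
        pos_ += count;
        return chunk;
    }

    bool finished() const { return pos_ == pcm_.size(); }

private:
    std::vector<std::int16_t> pcm_;
    std::size_t chunkSamples_;
    std::size_t pos_ = 0;
};
```

One option is to call `nextChunk()` from a periodic GLib timer (`g_timeout_add()`) and pass the samples to your `VirtualMic` sender, which avoids blocking the main loop with `sleep` calls.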

## Sample Repositories

### Official Samples

| Repository | Description |
|-----------|-------------|
| **[raw-recording-sample](https://github.com/zoom/videosdk-linux-raw-recording-sample)** | Raw audio/video capture |
| **[qt-quickstart](https://github.com/tanchunsiong/videosdk-linux-qt-quickstart)** | Qt6 UI integration |
| **[gtk-quickstart](https://github.com/tanchunsiong/videosdk-linux-gtk-quickstart)** | GTK3 UI integration |

### Sample Architecture

```
Headless Bot (Docker):
┌──────────────────────────────────┐
│  Virtual Audio Speaker/Mic       │
├──────────────────────────────────┤
│  Raw Data Processing             │
│  - YUV420 → File/Stream          │
└──────────────────────────────────┘
```

# Zoom Video SDK Linux - Complete Documentation Index

## Quick Start Path

**If you're new to the SDK, follow this order:**

1. **Read the architecture pattern** → [concepts/sdk-architecture-pattern.md](concepts/sdk-architecture-pattern.md)
   - Universal formula: Singleton → Delegate → Subscribe
   - Once you understand this, you can implement any feature

2. **Understand Linux specifics** → [concepts/raw-data-vs-canvas.md](concepts/raw-data-vs-canvas.md)
   - **CRITICAL**: Linux has NO Canvas API - raw data ONLY

3. **Implement session join** → [examples/session-join-pattern.md](examples/session-join-pattern.md)
   - Complete working JWT + session join code

4. **Set up your environment**
   - [troubleshooting/pulseaudio-setup.md](troubleshooting/pulseaudio-setup.md) - PulseAudio configuration (required for audio)
   - [troubleshooting/qt-dependencies.md](troubleshooting/qt-dependencies.md) - Qt5 library setup (bundled with SDK)

5. **Implement features** → Choose from examples below

---

## Documentation Structure

```
video-sdk/linux/
├── SKILL.md                          # This file - overview and navigation guide
├── RUNBOOK.md                        # 5-minute preflight and debugging checklist
├── linux.md                          # Platform summary
│
├── concepts/                         # Core architectural patterns
│   ├── sdk-architecture-pattern.md  # Universal formula for ANY feature
│   ├── singleton-hierarchy.md       # 5-level navigation guide
│   └── raw-data-vs-canvas.md        # Linux-specific: raw data ONLY
│
├── examples/                         # Complete working code
│   ├── session-join-pattern.md      # JWT auth + session join
│   └── command-channel.md           # Command channel with threading
│
├── troubleshooting/                  # Problem solving guides
│   ├── pulseaudio-setup.md          # Audio configuration
│   ├── qt-dependencies.md           # Qt5 library setup
│   ├── build-errors.md              # Common build issues
│   └── common-issues.md             # Quick diagnostic workflow
│
└── references/                       # Reference documentation
    └── linux-reference.md           # API hierarchy, methods, error codes
```

---

## By Use Case

### I want to build a headless bot
1. [SDK Architecture Pattern](concepts/sdk-architecture-pattern.md) - Understand the pattern
2. [Session Join Pattern](examples/session-join-pattern.md) - Join sessions
3. [PulseAudio Setup](troubleshooting/pulseaudio-setup.md) - Configure audio
4. [Raw Data vs Canvas](concepts/raw-data-vs-canvas.md) - Understand Linux differences

### I'm getting build errors
1. [Build Errors Guide](troubleshooting/build-errors.md) - SDK build issues
2. [Qt Dependencies](troubleshooting/qt-dependencies.md) - Qt5 setup
3. [Common Issues](troubleshooting/common-issues.md) - Quick diagnostics

### I'm getting runtime errors
1. [PulseAudio Setup](troubleshooting/pulseaudio-setup.md) - Audio not working
2. [Qt Dependencies](troubleshooting/qt-dependencies.md) - Library not found
3. [Common Issues](troubleshooting/common-issues.md) - Error code tables

### I want to use the command channel
1. [Command Channel](examples/command-channel.md) - Send/receive commands
2. [Common Issues](troubleshooting/common-issues.md) - Threading requirements

### I want to implement a specific feature
1. [SDK Architecture Pattern](concepts/sdk-architecture-pattern.md) - **START HERE!**
2. [Singleton Hierarchy](concepts/singleton-hierarchy.md) - Navigate to the feature
3. [API Reference](references/linux-reference.md) - Method signatures

---

## Most Critical Documents

### 1. SDK Architecture Pattern (MASTER DOCUMENT)
**[concepts/sdk-architecture-pattern.md](concepts/sdk-architecture-pattern.md)**

The universal 3-step pattern:
1. Get singleton (SDK, helpers, session, users)
2. Implement delegate (event callbacks)
3. Subscribe and use
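
The three steps can be sketched with stand-in types so the shape is visible without the SDK installed. Every `Demo*` class, `FrameCounter`, and `runPatternDemo` below is hypothetical; the real class and method names are in the API reference.

```cpp
#include <algorithm>
#include <cassert>
#include <map>
#include <string>
#include <vector>

// All types here are hypothetical stand-ins, not Zoom SDK classes.
struct DemoFrameDelegate {
    virtual ~DemoFrameDelegate() = default;
    virtual void onFrame(int width, int height) = 0;
};

class DemoVideoPipe {
public:
    void subscribe(DemoFrameDelegate* d) { assert(d); delegates_.push_back(d); }
    void unsubscribe(DemoFrameDelegate* d) {
        delegates_.erase(std::remove(delegates_.begin(), delegates_.end(), d),
                         delegates_.end());
    }
    // Simulates the SDK pushing one frame to every current subscriber.
    void deliver(int width, int height) {
        for (DemoFrameDelegate* d : delegates_) d->onFrame(width, height);
    }

private:
    std::vector<DemoFrameDelegate*> delegates_;
};

class DemoSdk {
public:
    static DemoSdk& instance() {
        static DemoSdk sdk;
        return sdk;
    }
    DemoVideoPipe& pipeFor(const std::string& user) { return pipes_[user]; }

private:
    std::map<std::string, DemoVideoPipe> pipes_;
};

// Step 2: implement the delegate.
struct FrameCounter : DemoFrameDelegate {
    int frames = 0;
    void onFrame(int, int) override { ++frames; }
};

int runPatternDemo() {
    // Step 1: get the singleton and navigate to a remote user's pipe.
    DemoVideoPipe& pipe = DemoSdk::instance().pipeFor("remote-user");

    // Step 3: subscribe, receive callbacks, then unsubscribe.
    FrameCounter counter;
    pipe.subscribe(&counter);
    pipe.deliver(640, 360);
    pipe.deliver(640, 360);
    pipe.unsubscribe(&counter);
    pipe.deliver(640, 360);  // Not counted: already unsubscribed.
    return counter.frames;
}
```

Unsubscribing before the delegate is destroyed matters: the pipe holds a raw pointer and would otherwise call into freed memory.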

### 2. Raw Data vs Canvas (LINUX-SPECIFIC)
**[concepts/raw-data-vs-canvas.md](concepts/raw-data-vs-canvas.md)**

**CRITICAL**: Unlike Windows/macOS, the Linux SDK has NO Canvas API. You MUST use the Raw Data Pipe.

### 3. PulseAudio Setup (MOST COMMON ISSUE)
**[troubleshooting/pulseaudio-setup.md](troubleshooting/pulseaudio-setup.md)**

Raw audio requires PulseAudio to be installed and `~/.config/zoomus.conf` to be configured.

### 4. Qt Dependencies
**[troubleshooting/qt-dependencies.md](troubleshooting/qt-dependencies.md)**

The SDK requires its bundled Qt5 libraries, NOT the system Qt5.

---

## Key Learnings

### Critical Discoveries

1. **Linux has NO Canvas API**
   - Windows/macOS have a Canvas API for SDK-rendered video
   - Linux MUST use the Raw Data Pipe
   - See: [Raw Data vs Canvas](concepts/raw-data-vs-canvas.md)

2. **PulseAudio is MANDATORY**
   - The SDK requires PulseAudio for raw audio
   - You must configure `~/.config/zoomus.conf`
   - See: [PulseAudio Setup](troubleshooting/pulseaudio-setup.md)

3. **Use Bundled Qt5, NOT System Qt5**
   - The SDK ships specific Qt5 versions
   - Copy them from `samples/qt_libs/`
   - See: [Qt Dependencies](troubleshooting/qt-dependencies.md)

4. **Helpers Control YOUR Streams Only**
   - `videoHelper->startVideo()` starts YOUR camera
   - To see others, subscribe to their VideoPipe
   - See: [Singleton Hierarchy](concepts/singleton-hierarchy.md)

5. **Virtual Devices for Headless**
   - Docker/headless hosts need a virtual audio speaker/mic
   - Set them on the session context before joining
   - See: [Session Join Pattern](examples/session-join-pattern.md)

6. **Always Use Heap Memory Mode**
   ```cpp
   // Set shareRawDataMemoryMode and audioRawDataMemoryMode the same way
   init_params.videoRawDataMemoryMode = ZoomVideoSDKRawDataMemoryModeHeap;
   ```

7. **GLib Main Loop Required**
   - `while`/`sleep` loops don't dispatch SDK events
   - You must use `g_main_loop_run()`
   - See: [Common Issues](troubleshooting/common-issues.md)

8. **All SDK Calls Must Be on the Main Thread**
   - SDK calls from background threads return error 2 (`Internal_Error`)
   - Use `g_idle_add()` to schedule them on the GLib main thread
   - See: [Command Channel](examples/command-channel.md)

9. **Command Channel is Session-Scoped**
   - Does NOT span across different sessions
   - Both sender and receiver must be in the same session
   - See: [Command Channel](examples/command-channel.md)
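
Items 7 and 8 describe one mechanism: a loop on the main thread that runs work queued by other threads. This sketch swaps GLib for a plain standard-library queue to show the idea; `MainThreadQueue` is hypothetical and does not replace the GLib loop the SDK needs.

```cpp
#include <cassert>
#include <condition_variable>
#include <functional>
#include <mutex>
#include <queue>
#include <utility>

// Hypothetical model of main-thread dispatch (not GLib, not the Zoom SDK).
class MainThreadQueue {
public:
    // Safe to call from any thread; plays the role of g_idle_add().
    void post(std::function<void()> task) {
        assert(task);
        {
            std::lock_guard<std::mutex> lock(mutex_);
            tasks_.push(std::move(task));
        }
        ready_.notify_one();
    }

    // Queues a stop request behind any work already posted.
    void quit() {
        post([this] { running_ = false; });
    }

    // Call on the main thread; plays the role of g_main_loop_run().
    void run() {
        running_ = true;
        while (running_) {
            std::function<void()> task;
            {
                std::unique_lock<std::mutex> lock(mutex_);
                ready_.wait(lock, [this] { return !tasks_.empty(); });
                task = std::move(tasks_.front());
                tasks_.pop();
            }
            task();  // Runs outside the lock, on the thread that called run().
        }
    }

private:
    std::mutex mutex_;
    std::condition_variable ready_;
    std::queue<std::function<void()>> tasks_;
    bool running_ = false;  // Only touched by the thread inside run().
};
```

A worker thread would post a lambda containing the SDK call instead of making the call directly. With real GLib, return `G_SOURCE_REMOVE` from the `g_idle_add()` callback so it runs once rather than repeatedly.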

---

## Quick Reference

### "My code won't compile"
→ [Build Errors Guide](troubleshooting/build-errors.md)

### "Audio not working"
→ [PulseAudio Setup](troubleshooting/pulseaudio-setup.md)

### "Library not found"
→ [Qt Dependencies](troubleshooting/qt-dependencies.md)

### "How do I implement [feature]?"
→ [SDK Architecture Pattern](concepts/sdk-architecture-pattern.md)

### "What does this error code mean?"
→ [Common Issues](troubleshooting/common-issues.md)

---

## Document Version

Based on **Zoom Video SDK for Linux v2.x**

---

**Happy coding!**

Remember: the [SDK Architecture Pattern](concepts/sdk-architecture-pattern.md) applies to every SDK feature. Read it first!

## Operations

- [RUNBOOK.md](RUNBOOK.md) - 5-minute preflight and debugging checklist.
