# Raw Data - The ONLY Rendering Option on Linux

## Linux vs Windows/Mac: Key Difference

**CRITICAL**: Unlike the Windows and macOS SDKs, the Linux SDK **does NOT have a Canvas API**.

| Platform | Canvas API | Raw Data Pipe |
|----------|-----------|---------------|
| **Windows** | ✅ Yes (SDK renders to HWND) | ✅ Yes (YUV420 frames) |
| **macOS** | ✅ Yes (SDK renders to NSView) | ✅ Yes (YUV420 frames) |
| **Linux** | ❌ **NO** | ✅ **ONLY OPTION** (YUV420 frames) |

**What this means**: On Linux, you MUST subscribe to the Raw Data Pipe and draw each frame yourself. The SDK will not render into a window for you as it does on Windows and macOS.

---

## What is Raw Data?

Raw data is uncompressed, unprocessed media data:
- **Video**: YUV420 (I420) format - separate Y, U, V planes
- **Audio**: PCM 16-bit format - raw audio samples
- **Share**: YUV420 format (same as video)

### YUV420 (I420) Format

```
Y Plane (Luminance - full resolution):
[Y Y Y Y Y Y Y Y]
[Y Y Y Y Y Y Y Y]
[Y Y Y Y Y Y Y Y]
[Y Y Y Y Y Y Y Y]

U Plane (Chrominance - 1/4 resolution):
[U U U U]
[U U U U]

V Plane (Chrominance - 1/4 resolution):
[V V V V]
[V V V V]
```
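
The layout above fixes the size of every plane. A minimal sketch of that arithmetic, assuming the planes are tightly packed (no row padding) and stored Y, then U, then V. `I420Layout` and `ComputeI420Layout` are hypothetical names, not SDK types.

```cpp
#include <cassert>
#include <cstddef>

// Hypothetical helper (not part of the SDK): byte layout of one I420 frame.
// Assumption: planes are tightly packed and stored in Y, U, V order.
struct I420Layout {
    std::size_t ySize;    // one byte per pixel
    std::size_t uvSize;   // size of the U plane (V is the same size)
    std::size_t uOffset;  // where U starts in a contiguous buffer
    std::size_t vOffset;  // where V starts in a contiguous buffer
    std::size_t total;    // Y + U + V
};

I420Layout ComputeI420Layout(int width, int height) {
    assert(width > 0 && height > 0);
    // Chroma is halved in both directions; round up so odd sizes keep their last row/column.
    const std::size_t chromaW = (static_cast<std::size_t>(width) + 1) / 2;
    const std::size_t chromaH = (static_cast<std::size_t>(height) + 1) / 2;

    I420Layout layout;
    layout.ySize = static_cast<std::size_t>(width) * height;
    layout.uvSize = chromaW * chromaH;
    layout.uOffset = layout.ySize;
    layout.vOffset = layout.ySize + layout.uvSize;
    layout.total = layout.ySize + 2 * layout.uvSize;
    return layout;
}
```

For the 8x4 frame drawn above this gives 32 Y bytes, 8 U bytes, and 8 V bytes (48 in total).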

**Why YUV420?**
- Efficient: 12 bits per pixel (vs 24 for RGB)
- Standard: Used by video codecs (H.264, VP8, VP9)
- Human vision: Less sensitive to color than brightness
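
The 12-bit figure comes from counting samples in one 2x2 block of pixels: four Y samples share one U and one V sample. A quick worked check, assuming 8-bit samples and taking 1280x720 as an illustrative frame size:

$$
\text{bits per pixel} = \frac{4 \cdot 8 + 8 + 8}{4} = 12
$$

$$
\text{I420: } 1280 \cdot 720 \cdot \frac{12}{8} = 1{,}382{,}400 \text{ bytes}
\qquad
\text{RGB: } 1280 \cdot 720 \cdot \frac{24}{8} = 2{,}764{,}800 \text{ bytes}
$$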

### PCM Audio Format

```
PCM 16-bit Mono (32kHz):
Sample Rate: 32000 Hz
Bit Depth: 16 bits per sample
Channels: 1 (mono)
Buffer: char* pointing to signed 16-bit samples (2 bytes each)
```
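
Because the buffer is typed as `char*`, lengths are in bytes, not samples. A small sketch of reading it back as samples and computing its duration, assuming the samples use the host byte order; `ToSamples` and `DurationMs` are hypothetical helpers.

```cpp
#include <cassert>
#include <cstddef>
#include <cstdint>
#include <cstring>
#include <vector>

// Hypothetical helper: copy a PCM byte buffer into signed 16-bit samples.
// Assumption: samples are stored in host byte order.
std::vector<std::int16_t> ToSamples(const char* buffer, std::size_t lenBytes) {
    assert(lenBytes % sizeof(std::int16_t) == 0);
    std::vector<std::int16_t> samples(lenBytes / sizeof(std::int16_t));
    // memcpy avoids alignment and aliasing problems from casting char* to int16_t*.
    if (!samples.empty()) {
        std::memcpy(samples.data(), buffer, lenBytes);
    }
    return samples;
}

// Hypothetical helper: playback length of a 16-bit PCM buffer in milliseconds.
double DurationMs(std::size_t lenBytes, unsigned sampleRate, unsigned channels) {
    const double bytesPerSecond = 2.0 * sampleRate * channels;
    return 1000.0 * lenBytes / bytesPerSecond;
}
```

At 32 kHz mono, 640 bytes hold 320 samples, or 10 ms of audio.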

---

## Raw Data Pipe Architecture

### Receive Pattern

```cpp
// 1. Implement delegate
class VideoRenderer : public IZoomVideoSDKRawDataPipeDelegate {
public:
    void onRawDataFrameReceived(YUVRawDataI420* data) override {
        // Receive YUV420 frame
        int width = data->GetStreamWidth();
        int height = data->GetStreamHeight();
        
        char* yBuffer = data->GetYBuffer();
        char* uBuffer = data->GetUBuffer();
        char* vBuffer = data->GetVBuffer();
        
        // Convert YUV to RGB
        unsigned char* rgbBuffer = ConvertYUVToRGB(yBuffer, uBuffer, vBuffer, width, height);
        
        // Render with Qt/GTK/SDL/OpenGL
        RenderFrame(rgbBuffer, width, height);
    }
    
    void onRawDataStatusChanged(RawDataStatus status) override {
        if (status == RawData_On) {
            printf("Video started\n");
        } else {
            printf("Video stopped\n");
        }
    }
};

// 2. Subscribe to user's video
IZoomVideoSDKUser* user = /* from callback */;
IZoomVideoSDKRawDataPipe* pipe = user->GetVideoPipe();
pipe->subscribe(ZoomVideoSDKResolution_720P, new VideoRenderer());
```
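
Before wiring up a UI, it can help to confirm the pipe delivers valid frames by copying the three planes into one buffer and writing it to disk. A minimal sketch, assuming even dimensions and tightly packed planes (the same assumption the samples in this guide make); `PackI420` is a hypothetical helper.

```cpp
#include <cassert>
#include <cstddef>
#include <vector>

// Hypothetical helper: concatenate Y, U, V into one owned I420 buffer.
// Assumption: even width/height and no padding between rows.
std::vector<char> PackI420(const char* y, const char* u, const char* v,
                           int width, int height) {
    assert(width % 2 == 0 && height % 2 == 0);
    const std::size_t ySize = static_cast<std::size_t>(width) * height;
    const std::size_t uvSize = ySize / 4;

    std::vector<char> frame;
    frame.reserve(ySize + 2 * uvSize);
    frame.insert(frame.end(), y, y + ySize);   // full-resolution luma
    frame.insert(frame.end(), u, u + uvSize);  // quarter-size chroma
    frame.insert(frame.end(), v, v + uvSize);  // quarter-size chroma
    return frame;
}
```

Appending each packed frame to a file (for example `out.yuv`, a placeholder name) produces raw video you can check with `ffplay -f rawvideo -pixel_format yuv420p -video_size 1280x720 out.yuv`, as long as the resolution stays constant and matches the stream.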

### Send Pattern (Virtual Devices)

```cpp
// 1. Implement virtual video source
class VirtualCamera : public IZoomVideoSDKVideoSource {
    IZoomVideoSDKVideoSender* sender_;
    
public:
    void onInitialize(IZoomVideoSDKVideoSender* sender,
                     IVideoSDKVector<VideoSourceCapability>* caps,
                     VideoSourceCapability& suggest) override {
        sender_ = sender;
    }
    
    void onStartSend() override {
        // Start sending frames
        while (sending_) {
            // Load or generate YUV420 frame
            char* yBuffer = /* Y plane */;
            char* uBuffer = /* U plane */;
            char* vBuffer = /* V plane */;
            
            sender_->sendVideoFrame(yBuffer, uBuffer, vBuffer, 
                                   width, height, 0, rotation);
            
            std::this_thread::sleep_for(std::chrono::milliseconds(33));  // ~30 FPS
        }
    }
    
    void onStopSend() override {
        sending_ = false;
    }
    
    void onPropertyChange(...) override {}
    void onUninitialized() override { sender_ = nullptr; }
    
private:
    bool sending_ = false;
};

// 2. Set before joining
session_context.externalVideoSource = new VirtualCamera();
```
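
A virtual camera needs frames to send, and a synthetic pattern removes file loading from the first test. One possible generator, assuming limited-range luma (16 = black, 235 = white) and neutral chroma (128); `TestFrame`, `MakeTestFrame`, and the bar size and speed are illustrative choices.

```cpp
#include <cassert>
#include <cstddef>
#include <vector>

// Hypothetical container for one I420 frame (not an SDK type).
struct TestFrame {
    std::vector<char> y, u, v;
};

// Black frame with a white vertical bar that moves right on each frameIndex.
TestFrame MakeTestFrame(int width, int height, int frameIndex) {
    const int barWidth = 8;  // assumed bar width in pixels
    const int step = 4;      // assumed movement per frame in pixels
    assert(width > barWidth && width % 2 == 0 && height % 2 == 0 && frameIndex >= 0);

    const std::size_t ySize = static_cast<std::size_t>(width) * height;
    TestFrame frame;
    frame.y.assign(ySize, static_cast<char>(16));       // black background
    frame.u.assign(ySize / 4, static_cast<char>(128));  // neutral chroma: no color
    frame.v.assign(ySize / 4, static_cast<char>(128));

    const int start = (frameIndex * step) % width;
    for (int row = 0; row < height; ++row) {
        for (int i = 0; i < barWidth; ++i) {
            const int col = (start + i) % width;  // wrap at the right edge
            frame.y[static_cast<std::size_t>(row) * width + col] = static_cast<char>(235);
        }
    }
    return frame;
}
```

A moving bar makes dropped frames and wrong dimensions easy to spot on the receiving side.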

---

## YUV to RGB Conversion

**Usually required for rendering**: Most UI frameworks (including Qt and GTK) expect RGB/RGBA, not YUV.

### ITU-R BT.601 Formula

```cpp
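#include <algorithm>

// Assumes even width/height and tightly packed planes.
// rgbBuffer must hold width * height * 3 bytes; output byte order is R, G, B.
void ConvertYUV420ToRGB(char* yBuffer, char* uBuffer, char* vBuffer,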
                        int width, int height, unsigned char* rgbBuffer) {
    for (int y = 0; y < height; y++) {
        for (int x = 0; x < width; x++) {
            int yIndex = y * width + x;
            int uvIndex = (y / 2) * (width / 2) + (x / 2);
            
            int Y = (unsigned char)yBuffer[yIndex];
            int U = (unsigned char)uBuffer[uvIndex];
            int V = (unsigned char)vBuffer[uvIndex];
            
            // BT.601 limited range (Y in 16-235), coefficients scaled by 256
            int C = Y - 16;
            int D = U - 128;
            int E = V - 128;
            
            int R = (298 * C + 409 * E + 128) >> 8;
            int G = (298 * C - 100 * D - 208 * E + 128) >> 8;
            int B = (298 * C + 516 * D + 128) >> 8;
            
            // Clamp to [0, 255]
            R = std::max(0, std::min(255, R));
            G = std::max(0, std::min(255, G));
            B = std::max(0, std::min(255, B));
            
            // Store RGB
            int rgbIndex = yIndex * 3;
            rgbBuffer[rgbIndex + 0] = (unsigned char)R;
            rgbBuffer[rgbIndex + 1] = (unsigned char)G;
            rgbBuffer[rgbIndex + 2] = (unsigned char)B;
        }
    }
}
```
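
The integer constants are the BT.601 coefficients multiplied by 256 (for example, 298/256 is about 1.164), and the `+ 128` rounds before the shift. Isolating the per-pixel math makes it easy to check against known colors; a short sketch, where `Rgb` and `YuvToRgb` are hypothetical names.

```cpp
#include <algorithm>
#include <cassert>

// Hypothetical result type for one pixel.
struct Rgb {
    int r, g, b;
};

static int ClampToByte(int value) {
    return std::max(0, std::min(255, value));
}

// Same fixed-point BT.601 limited-range formula, applied to a single pixel.
Rgb YuvToRgb(int Y, int U, int V) {
    assert(Y >= 0 && Y <= 255 && U >= 0 && U <= 255 && V >= 0 && V <= 255);
    const int C = Y - 16;   // remove the luma offset
    const int D = U - 128;  // center chroma on zero
    const int E = V - 128;

    Rgb out;
    out.r = ClampToByte((298 * C + 409 * E + 128) >> 8);
    out.g = ClampToByte((298 * C - 100 * D - 208 * E + 128) >> 8);
    out.b = ClampToByte((298 * C + 516 * D + 128) >> 8);
    return out;
}
```

`YuvToRgb(16, 128, 128)` gives black (0, 0, 0), `YuvToRgb(235, 128, 128)` gives white (255, 255, 255), and `YuvToRgb(81, 90, 240)` gives red (255, 0, 0).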

### Optimized with libyuv (Recommended)

```cpp
#include <libyuv/convert.h>

void ConvertYUV420ToRGB(char* yBuffer, char* uBuffer, char* vBuffer,
                        int width, int height, unsigned char* rgbBuffer) {
    libyuv::I420ToRGB24(
        (const uint8_t*)yBuffer, width,
        (const uint8_t*)uBuffer, width / 2,
        (const uint8_t*)vBuffer, width / 2,
        rgbBuffer, width * 3,
        width, height
    );
}
```

**Install libyuv**:
```bash
sudo apt install -y libyuv-dev
```

---

## Rendering Options

### Option 1: Qt (Recommended for Cross-Platform)

```cpp
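#include <QImage>
#include <QPainter>
#include <QPixmap>
#include <QWidget>

// QWidget must be the first base class so moc can process Q_OBJECT
class QtVideoWidget : public QWidget, public IZoomVideoSDKRawDataPipeDelegate {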
    Q_OBJECT
    
signals:
    void frameReceived(QImage frame);
    
public:
    QtVideoWidget(QWidget* parent = nullptr) : QWidget(parent) {
        connect(this, &QtVideoWidget::frameReceived,
                this, &QtVideoWidget::updateFrame);
    }
    
    void onRawDataFrameReceived(YUVRawDataI420* data) override {
        int width = data->GetStreamWidth();
        int height = data->GetStreamHeight();
        
        // Convert YUV to RGB
        unsigned char* rgbBuffer = new unsigned char[width * height * 3];
        ConvertYUV420ToRGB(data->GetYBuffer(), data->GetUBuffer(), data->GetVBuffer(),
                          width, height, rgbBuffer);
        
        // Create QImage (takes ownership of buffer)
        QImage img(rgbBuffer, width, height, width * 3, QImage::Format_RGB888,
                  [](void* ptr) { delete[] (unsigned char*)ptr; }, rgbBuffer);
        
        // Emit signal (thread-safe)
        emit frameReceived(img.copy());
    }
    
    void onRawDataStatusChanged(RawDataStatus status) override {}
    
private slots:
    void updateFrame(QImage img) {
        pixmap_ = QPixmap::fromImage(img);
        update();  // Trigger repaint
    }
    
protected:
    void paintEvent(QPaintEvent*) override {
        if (!pixmap_.isNull()) {
            QPainter painter(this);
            painter.drawPixmap(rect(), pixmap_);
        }
    }
    
private:
    QPixmap pixmap_;
};
```
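
`painter.drawPixmap(rect(), pixmap_)` stretches the frame to fill the widget, which distorts the picture when the aspect ratios differ. A framework-neutral sketch of letterboxing; `FitRect` and `FitKeepingAspect` are hypothetical names.

```cpp
#include <cassert>

// Hypothetical rectangle type: top-left corner plus size.
struct FitRect {
    int x, y, w, h;
};

// Largest centered rectangle inside dstW x dstH with the source aspect ratio.
FitRect FitKeepingAspect(int srcW, int srcH, int dstW, int dstH) {
    assert(srcW > 0 && srcH > 0 && dstW > 0 && dstH > 0);
    FitRect r;
    // Cross-multiply to compare srcW/srcH with dstW/dstH without floating point.
    if (static_cast<long long>(srcW) * dstH > static_cast<long long>(dstW) * srcH) {
        r.w = dstW;  // source is wider: bars above and below
        r.h = static_cast<int>(static_cast<long long>(dstW) * srcH / srcW);
    } else {
        r.h = dstH;  // source is taller or equal: bars left and right
        r.w = static_cast<int>(static_cast<long long>(dstH) * srcW / srcH);
    }
    r.x = (dstW - r.w) / 2;
    r.y = (dstH - r.h) / 2;
    return r;
}
```

In `paintEvent`, the result can be passed as `painter.drawPixmap(QRect(r.x, r.y, r.w, r.h), pixmap_)`. A 1280x720 frame in an 800x800 widget lands at (0, 175) with size 800x450.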

### Option 2: GTK with Cairo

```cpp
class GtkVideoRenderer : public IZoomVideoSDKRawDataPipeDelegate {
public:
    GtkVideoRenderer(GtkWidget* drawingArea) : drawing_area_(drawingArea) {
        g_signal_connect(drawing_area_, "draw", G_CALLBACK(on_draw_static), this);
    }
    
    void onRawDataFrameReceived(YUVRawDataI420* data) override {
        int width = data->GetStreamWidth();
        int height = data->GetStreamHeight();
        
        // Allocate RGB buffer
        std::lock_guard<std::mutex> lock(mutex_);
        if (rgb_buffer_) delete[] rgb_buffer_;
        rgb_buffer_ = new unsigned char[width * height * 3];
        width_ = width;
        height_ = height;
        
        // Convert YUV to RGB
        ConvertYUV420ToRGB(data->GetYBuffer(), data->GetUBuffer(), data->GetVBuffer(),
                          width, height, rgb_buffer_);
        
        // Trigger redraw on main thread
        g_idle_add([](gpointer user_data) {
            gtk_widget_queue_draw((GtkWidget*)user_data);
            return G_SOURCE_REMOVE;
        }, drawing_area_);
    }
    
    void onRawDataStatusChanged(RawDataStatus status) override {}
    
private:
    static gboolean on_draw_static(GtkWidget* widget, cairo_t* cr, gpointer user_data) {
        return ((GtkVideoRenderer*)user_data)->on_draw(widget, cr);
    }
    
    gboolean on_draw(GtkWidget* widget, cairo_t* cr) {
        std::lock_guard<std::mutex> lock(mutex_);
        if (!rgb_buffer_) return FALSE;
        
        // Create Cairo surface from RGB buffer
        cairo_surface_t* surface = cairo_image_surface_create_for_data(
            rgb_buffer_,
            CAIRO_FORMAT_RGB24,
            width_, height_,
            cairo_format_stride_for_width(CAIRO_FORMAT_RGB24, width_)
        );
        
        // Scale to widget size
        int widget_width = gtk_widget_get_allocated_width(widget);
        int widget_height = gtk_widget_get_allocated_height(widget);
        
        cairo_scale(cr, 
                   (double)widget_width / width_,
                   (double)widget_height / height_);
        
        // Draw
        cairo_set_source_surface(cr, surface, 0, 0);
        cairo_paint(cr);
        
        cairo_surface_destroy(surface);
        return TRUE;
    }
    
    GtkWidget* drawing_area_;
    unsigned char* rgb_buffer_ = nullptr;
    int width_ = 0;
    int height_ = 0;
    std::mutex mutex_;
};
```

### Option 3: SDL2 (Lightweight)

```cpp
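#include <SDL2/SDL.h>

// SDL render calls must run on the thread that created the window and renderer.
class SDL2VideoRenderer : public IZoomVideoSDKRawDataPipeDelegate {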
public:
    SDL2VideoRenderer() {
        SDL_Init(SDL_INIT_VIDEO);
        window_ = SDL_CreateWindow("Zoom Video", 
                                   SDL_WINDOWPOS_CENTERED, SDL_WINDOWPOS_CENTERED,
                                   1280, 720, SDL_WINDOW_SHOWN | SDL_WINDOW_RESIZABLE);
        renderer_ = SDL_CreateRenderer(window_, -1, SDL_RENDERER_ACCELERATED);
    }
    
    ~SDL2VideoRenderer() {
        if (texture_) SDL_DestroyTexture(texture_);
        if (renderer_) SDL_DestroyRenderer(renderer_);
        if (window_) SDL_DestroyWindow(window_);
        SDL_Quit();
    }
    
    void onRawDataFrameReceived(YUVRawDataI420* data) override {
        int width = data->GetStreamWidth();
        int height = data->GetStreamHeight();
        
        // Create texture if needed
        if (!texture_ || width_ != width || height_ != height) {
            if (texture_) SDL_DestroyTexture(texture_);
            texture_ = SDL_CreateTexture(renderer_, SDL_PIXELFORMAT_IYUV,
                                        SDL_TEXTUREACCESS_STREAMING, width, height);
            width_ = width;
            height_ = height;
        }
        
        // Update texture with YUV data (no conversion needed!)
        SDL_UpdateYUVTexture(texture_, nullptr,
                            (Uint8*)data->GetYBuffer(), width,
                            (Uint8*)data->GetUBuffer(), width / 2,
                            (Uint8*)data->GetVBuffer(), width / 2);
        
        // Render
        SDL_RenderClear(renderer_);
        SDL_RenderCopy(renderer_, texture_, nullptr, nullptr);
        SDL_RenderPresent(renderer_);
    }
    
    void onRawDataStatusChanged(RawDataStatus status) override {}
    
private:
    SDL_Window* window_ = nullptr;
    SDL_Renderer* renderer_ = nullptr;
    SDL_Texture* texture_ = nullptr;
    int width_ = 0;
    int height_ = 0;
};
```

**Advantage**: SDL2 supports YUV textures natively - no RGB conversion needed!
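
If frames arrive on a different thread from the one that owns the SDL renderer, the callback should only copy the frame and let the render loop draw it. A minimal single-slot mailbox for that handoff, assuming it is acceptable to drop a frame the render loop has not picked up yet; `OwnedFrame` and `LatestFrame` are hypothetical types.

```cpp
#include <cassert>
#include <mutex>
#include <utility>
#include <vector>

// Hypothetical owned copy of one frame (not an SDK type).
struct OwnedFrame {
    int width = 0;
    int height = 0;
    std::vector<char> i420;  // Y, U, V planes back to back
};

// Single-slot mailbox: the producer overwrites, the consumer takes the newest frame.
class LatestFrame {
public:
    // Call from the SDK callback with a copy of the frame data.
    void Put(OwnedFrame frame) {
        assert(frame.width > 0 && frame.height > 0);
        std::lock_guard<std::mutex> lock(mutex_);
        slot_ = std::move(frame);  // replaces any frame that was never drawn
        fresh_ = true;
    }

    // Call from the render loop; returns false when no new frame has arrived.
    bool Take(OwnedFrame& out) {
        std::lock_guard<std::mutex> lock(mutex_);
        if (!fresh_) return false;
        out = std::move(slot_);
        fresh_ = false;
        return true;
    }

private:
    std::mutex mutex_;
    OwnedFrame slot_;
    bool fresh_ = false;
};
```

Keeping only the newest frame bounds both memory use and latency when rendering falls behind.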

### Option 4: OpenGL (High Performance)

```cpp
class OpenGLVideoRenderer : public IZoomVideoSDKRawDataPipeDelegate {
public:
    void onRawDataFrameReceived(YUVRawDataI420* data) override {
        // Upload YUV planes as textures
        glBindTexture(GL_TEXTURE_2D, yTexture_);
        glTexImage2D(GL_TEXTURE_2D, 0, GL_LUMINANCE, 
                    width, height, 0, GL_LUMINANCE, GL_UNSIGNED_BYTE, 
                    data->GetYBuffer());
        
        glBindTexture(GL_TEXTURE_2D, uTexture_);
        glTexImage2D(GL_TEXTURE_2D, 0, GL_LUMINANCE, 
                    width/2, height/2, 0, GL_LUMINANCE, GL_UNSIGNED_BYTE, 
                    data->GetUBuffer());
        
        glBindTexture(GL_TEXTURE_2D, vTexture_);
        glTexImage2D(GL_TEXTURE_2D, 0, GL_LUMINANCE, 
                    width/2, height/2, 0, GL_LUMINANCE, GL_UNSIGNED_BYTE, 
                    data->GetVBuffer());
        
        // Use shader to convert YUV to RGB on GPU
        RenderWithYUVShader();
    }
    
    void onRawDataStatusChanged(RawDataStatus status) override {}
    
private:
    GLuint yTexture_, uTexture_, vTexture_;
};
```
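
`RenderWithYUVShader()` is left to the application. One possible fragment shader for it, assuming GLSL 1.20, BT.601 limited range, and one single-channel texture per plane; the uniform and varying names are hypothetical. A CPU mirror of the same math is included so the constants can be checked without a GL context.

```cpp
#include <algorithm>
#include <cassert>

// Assumed GLSL 1.20 fragment shader; yTex/uTex/vTex/texCoord are hypothetical names.
const char* const kYuvFragmentShader = R"(#version 120
uniform sampler2D yTex;
uniform sampler2D uTex;
uniform sampler2D vTex;
varying vec2 texCoord;

void main() {
    float y = 1.164 * (texture2D(yTex, texCoord).r - 16.0 / 255.0);
    float u = texture2D(uTex, texCoord).r - 128.0 / 255.0;
    float v = texture2D(vTex, texCoord).r - 128.0 / 255.0;
    vec3 rgb = vec3(y + 1.596 * v,
                    y - 0.391 * u - 0.813 * v,
                    y + 2.018 * u);
    gl_FragColor = vec4(clamp(rgb, 0.0, 1.0), 1.0);
}
)";

struct RgbF {
    float r, g, b;
};

static float Clamp01(float x) {
    return std::max(0.0f, std::min(1.0f, x));
}

// CPU mirror of the shader; inputs are normalized texel values in [0, 1].
RgbF ShaderReference(float Y, float U, float V) {
    assert(Y >= 0.0f && Y <= 1.0f && U >= 0.0f && U <= 1.0f && V >= 0.0f && V <= 1.0f);
    const float y = 1.164f * (Y - 16.0f / 255.0f);
    const float u = U - 128.0f / 255.0f;
    const float v = V - 128.0f / 255.0f;

    RgbF out;
    out.r = Clamp01(y + 1.596f * v);
    out.g = Clamp01(y - 0.391f * u - 0.813f * v);
    out.b = Clamp01(y + 2.018f * u);
    return out;
}
```

All three planes are sampled with the same normalized coordinate, so the GPU upscales the half-size U and V textures as part of the lookup.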

---

## Performance Considerations

### CPU vs GPU Conversion

| Method | Performance | Complexity |
|--------|-------------|-----------|
| **Manual CPU** | Slowest | Simple |
| **libyuv (SIMD)** | Fast | Simple |
| **SDL2 YUV texture** | Very Fast | Simple |
| **OpenGL shader** | Fastest | Complex |

**Recommendation**:
- **Simple apps**: libyuv
- **Cross-platform**: Qt + libyuv
- **Performance-critical**: SDL2 or OpenGL

### Memory Management

**CRITICAL**: YUV frames are large (about 1.4 MB each at 1280x720). Use heap mode, and match every `AddRef()` with exactly one `Release()` once you have finished with the frame.

```cpp
// Initialize with heap mode
init_params.videoRawDataMemoryMode = ZoomVideoSDKRawDataMemoryModeHeap;
init_params.shareRawDataMemoryMode = ZoomVideoSDKRawDataMemoryModeHeap;

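// Reference counting for async processing
void onRawDataFrameReceived(YUVRawDataI420* data) override {
    if (data->CanAddRef()) {
        data->AddRef();  // Keep the frame alive after this callback returns
        
        // Queue for background processing (the queue must be thread-safe)
        processing_queue_.push(data);
    }
}

// Later, on the worker thread (ProcessQueuedFrame is a hypothetical app function)
void ProcessQueuedFrame(YUVRawDataI420* data) {
    // Read the Y/U/V buffers here, then drop the reference taken in the callback
    data->Release();
}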
```
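
A bounded queue can keep the `AddRef()`/`Release()` pairing in one place and cap memory when the worker falls behind. A sketch under these assumptions: `FrameQueue` is a hypothetical class, `MockFrame` stands in for `YUVRawDataI420` so the code compiles without the SDK, and new frames are dropped when the queue is full.

```cpp
#include <cassert>
#include <cstddef>
#include <mutex>
#include <queue>

// Hypothetical stand-in for YUVRawDataI420 that only counts references.
struct MockFrame {
    int refs = 1;
    bool CanAddRef() const { return true; }
    void AddRef() { ++refs; }
    void Release() { --refs; }
};

template <typename Frame>
class FrameQueue {
public:
    explicit FrameQueue(std::size_t maxSize) : maxSize_(maxSize) { assert(maxSize > 0); }

    ~FrameQueue() {
        // Release anything that was queued but never processed.
        while (!queue_.empty()) {
            queue_.front()->Release();
            queue_.pop();
        }
    }

    // SDK callback side: takes a reference only if the frame is actually queued.
    bool Push(Frame* frame) {
        if (!frame->CanAddRef()) return false;
        std::lock_guard<std::mutex> lock(mutex_);
        if (queue_.size() >= maxSize_) return false;  // drop instead of growing
        frame->AddRef();
        queue_.push(frame);
        return true;
    }

    // Worker side: runs `process` outside the lock, then drops the reference.
    // Assumption: `process` does not throw.
    template <typename Fn>
    bool ProcessOne(Fn process) {
        Frame* frame = nullptr;
        {
            std::lock_guard<std::mutex> lock(mutex_);
            if (queue_.empty()) return false;
            frame = queue_.front();
            queue_.pop();
        }
        process(frame);
        frame->Release();
        return true;
    }

private:
    const std::size_t maxSize_;
    std::mutex mutex_;
    std::queue<Frame*> queue_;
};
```

With the SDK, the instantiation would be `FrameQueue<YUVRawDataI420>`.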

### Frame Rate Control

```cpp
class ThrottledRenderer : public IZoomVideoSDKRawDataPipeDelegate {
    auto last_frame_ = std::chrono::steady_clock::now();
    const int target_fps_ = 30;
    
    void onRawDataFrameReceived(YUVRawDataI420* data) override {
        auto now = std::chrono::steady_clock::now();
        auto elapsed = std::chrono::duration_cast<std::chrono::milliseconds>(now - last_frame_);
        
        // Throttle to target FPS
        if (elapsed.count() < (1000 / target_fps_)) {
            return;  // Skip frame
        }
        
        last_frame_ = now;
        RenderFrame(data);
    }
};
```
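
Measuring from the last rendered frame has a side effect: if frames arrive every 32 ms, each one after a render falls just under the 33 ms threshold, so only every second frame is drawn. An alternative sketch using a deadline that advances by a fixed interval; `FrameLimiter` is a hypothetical class and timestamps are assumed to be monotonic microseconds.

```cpp
#include <cassert>
#include <cstdint>

// Hypothetical deadline-based limiter.
// Assumption: nowUs comes from a monotonic clock, in microseconds.
class FrameLimiter {
public:
    explicit FrameLimiter(int targetFps) {
        assert(targetFps > 0);
        intervalUs_ = 1000000 / targetFps;
    }

    bool ShouldRender(std::int64_t nowUs) {
        if (started_ && nowUs < nextDueUs_) return false;  // too early: skip

        if (!started_ || nowUs - nextDueUs_ >= intervalUs_) {
            nextDueUs_ = nowUs + intervalUs_;  // first frame or long stall: resynchronize
        } else {
            nextDueUs_ += intervalUs_;  // stay on the fixed schedule
        }
        started_ = true;
        return true;
    }

private:
    std::int64_t intervalUs_ = 0;
    std::int64_t nextDueUs_ = 0;
    bool started_ = false;
};
```

With a 30 FPS target and 32 frames spaced 32 ms apart, this renders 30 of them, where the elapsed-time check renders about half.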

---

## Audio Raw Data

### Receive Audio

```cpp
// In IZoomVideoSDKDelegate
void onMixedAudioRawDataReceived(AudioRawData* data) override {
    char* buffer = data->GetBuffer();           // PCM 16-bit
    unsigned int len = data->GetBufferLen();    // Bytes
    unsigned int sampleRate = data->GetSampleRate();  // Hz
    unsigned int channels = data->GetChannelNum();    // 1=mono, 2=stereo
    
    // Play or save audio
    PlayAudio(buffer, len, sampleRate, channels);
}

void onOneWayAudioRawDataReceived(AudioRawData* data, IZoomVideoSDKUser* user) override {
    // Per-user audio
}
```
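
To save the audio instead of playing it, the PCM bytes need a header before most players will open them. A minimal sketch of the standard 44-byte PCM WAV header, assuming 16-bit little-endian samples; `MakeWavHeader` is a hypothetical helper fed by the `sampleRate` and `channels` values read above.

```cpp
#include <cassert>
#include <cstdint>
#include <vector>

// Hypothetical helper: 44-byte RIFF/WAVE header for 16-bit PCM.
std::vector<std::uint8_t> MakeWavHeader(std::uint32_t dataBytes,
                                        std::uint32_t sampleRate,
                                        std::uint16_t channels) {
    const std::uint32_t bitsPerSample = 16;
    const std::uint32_t blockAlign = channels * bitsPerSample / 8;  // bytes per sample frame

    std::vector<std::uint8_t> header;
    auto tag = [&header](const char* s) { header.insert(header.end(), s, s + 4); };
    auto littleEndian = [&header](std::uint32_t value, int bytes) {
        for (int i = 0; i < bytes; ++i) {
            header.push_back(static_cast<std::uint8_t>((value >> (8 * i)) & 0xFF));
        }
    };

    tag("RIFF");
    littleEndian(36 + dataBytes, 4);  // file size minus the first 8 bytes
    tag("WAVE");
    tag("fmt ");
    littleEndian(16, 4);              // size of the fmt chunk
    littleEndian(1, 2);               // format 1 = integer PCM
    littleEndian(channels, 2);
    littleEndian(sampleRate, 4);
    littleEndian(sampleRate * blockAlign, 4);  // bytes per second
    littleEndian(blockAlign, 2);
    littleEndian(bitsPerSample, 2);
    tag("data");
    littleEndian(dataBytes, 4);

    assert(header.size() == 44);
    return header;
}
```

The total size is only known when recording stops, so a common approach is to write a placeholder header first, append each buffer, then seek back and rewrite the header.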

### Send Audio (Virtual Mic)

```cpp
class VirtualMic : public IZoomVideoSDKVirtualAudioMic {
    IZoomVideoSDKAudioSender* sender_;
    
    void onMicInitialize(IZoomVideoSDKAudioSender* sender) override {
        sender_ = sender;
    }
    
    void onMicStartSend() override {
        // Load PCM audio file
        char* audioBuffer = LoadPCMAudio("audio.pcm");
        int length = GetAudioLength();
        int sampleRate = 32000;
        
        // Send in chunks
        int chunkSize = sampleRate * 2 / 100;  // 10ms chunks (16-bit = 2 bytes)
        for (int offset = 0; offset < length; offset += chunkSize) {
            sender_->Send(audioBuffer + offset, chunkSize, sampleRate);
            std::this_thread::sleep_for(std::chrono::milliseconds(10));
        }
    }
    
    void onMicStopSend() override {}
    void onMicUninitialized() override { sender_ = nullptr; }
};
```
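
`LoadPCMAudio` and `GetAudioLength` are left to the application. One way to cover both is to read the file into a vector and pre-split it into equal chunks, assuming a headerless 16-bit PCM file; `ReadPcmFile` and `SplitPcm` are hypothetical helpers, and padding the last chunk with silence is a design choice, not an SDK requirement.

```cpp
#include <algorithm>
#include <cassert>
#include <cstddef>
#include <fstream>
#include <iterator>
#include <string>
#include <vector>

// Hypothetical helper: read a headerless PCM file; returns empty if it cannot be opened.
std::vector<char> ReadPcmFile(const std::string& path) {
    std::ifstream in(path, std::ios::binary);
    return std::vector<char>(std::istreambuf_iterator<char>(in),
                             std::istreambuf_iterator<char>());
}

// Hypothetical helper: split 16-bit PCM into fixed-duration chunks.
std::vector<std::vector<char>> SplitPcm(const std::vector<char>& pcm,
                                        int sampleRate, int channels, int chunkMs) {
    const std::size_t chunkBytes =
        static_cast<std::size_t>(sampleRate) * chunkMs / 1000 * channels * 2;
    assert(chunkBytes > 0);

    std::vector<std::vector<char>> chunks;
    for (std::size_t offset = 0; offset < pcm.size(); offset += chunkBytes) {
        const std::size_t n = std::min(chunkBytes, pcm.size() - offset);
        std::vector<char> chunk(chunkBytes, 0);  // zero bytes are silence in signed PCM
        std::copy(pcm.begin() + offset, pcm.begin() + offset + n, chunk.begin());
        chunks.push_back(chunk);
    }
    return chunks;
}
```

At 32 kHz mono with 10 ms chunks, each chunk is 640 bytes, matching `sampleRate * 2 / 100`.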

---

## Summary

| Feature | Linux SDK |
|---------|-----------|
| **Canvas API** | ❌ Not available |
| **Raw Data Pipe** | ✅ ONLY rendering option |
| **YUV to RGB** | ✅ Required for most UIs |
| **Qt Integration** | ✅ Recommended |
| **GTK Integration** | ✅ Supported |
| **SDL2** | ✅ Very fast (native YUV textures) |
| **OpenGL** | ✅ Fastest (GPU shader conversion) |
| **Virtual Devices** | ✅ For custom media injection |
| **Memory Mode** | ✅ Always use Heap |

**Key Takeaway**: Linux requires manual rendering. Choose a rendering framework: Qt and GTK need YUV to RGB conversion on the CPU, OpenGL does it in a shader, and SDL2 accepts YUV textures directly.

---

## See Also

- **[SDK Architecture Pattern](sdk-architecture-pattern.md)** - Universal pattern
- **[Raw Video Capture](../examples/raw-video-capture.md)** - Complete capture example
- **[Raw Audio Capture](../examples/raw-audio-capture.md)** - Audio capture example
- **[Qt/GTK Integration](../examples/qt-gtk-integration.md)** - UI framework integration
- **[Virtual Audio/Video](../examples/virtual-audio-video.md)** - Custom media injection
