# SDK Architecture Pattern - Universal Formula

## The 3-Step Pattern for ANY Feature

**Once you understand this pattern, you can implement ANY Zoom Video SDK feature**. The SDK follows a consistent architectural pattern across all features.

### Pattern Overview

```
1. Get Singleton/Helper → 2. Implement Delegate → 3. Subscribe & Use
```

This pattern applies to:
- Video subscription
- Audio processing
- Screen sharing
- Raw data capture
- Raw data injection (virtual devices)
- Recording
- Live streaming
- Transcription
- Commands
- Chat
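
The three steps can be seen in isolation in a minimal sketch that builds without the SDK. Every type here (`MiniSdk`, `ChatHelper`, `IChatDelegate`, `Inbox`) is a hypothetical stand-in that only mimics the shape of the pattern; none of them are Zoom classes.

```cpp
#include <cassert>
#include <string>
#include <vector>

// All types below are hypothetical stand-ins, not Zoom SDK classes.

// The interface the application implements to receive events.
class IChatDelegate {
public:
    virtual ~IChatDelegate() = default;
    virtual void onMessage(const std::string& text) = 0;
};

// A feature helper: keeps subscribers and raises events on them.
class ChatHelper {
public:
    void subscribe(IChatDelegate* delegate) {
        assert(delegate != nullptr);
        delegates_.push_back(delegate);
    }
    void send(const std::string& text) {
        for (IChatDelegate* d : delegates_) d->onMessage(text);
    }

private:
    std::vector<IChatDelegate*> delegates_;  // non-owning pointers
};

// The root singleton that hands out helpers.
class MiniSdk {
public:
    static MiniSdk& instance() {
        static MiniSdk sdk;
        return sdk;
    }
    ChatHelper* getChatHelper() { return &chat_; }

private:
    MiniSdk() = default;
    ChatHelper chat_;
};

// Step 2: implement the delegate.
class Inbox : public IChatDelegate {
public:
    void onMessage(const std::string& text) override { messages.push_back(text); }
    std::vector<std::string> messages;
};

void runThreeSteps(Inbox& inbox) {
    ChatHelper* chat = MiniSdk::instance().getChatHelper();  // Step 1: get helper
    chat->subscribe(&inbox);                                 // Step 3: subscribe...
    chat->send("hello");                                     // ...and use
}
```

The helper stores a raw pointer, so the delegate has to outlive its subscription.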

---

## Step 1: Get Singleton/Helper

The SDK exposes features through a singleton hierarchy. Create the SDK object once, then ask it for the helper you need:

```cpp
// Main SDK singleton
IZoomVideoSDK* video_sdk_obj = CreateZoomVideoSDKObj();

// Get helpers for specific features
IZoomVideoSDKAudioHelper* audio = video_sdk_obj->getAudioHelper();
IZoomVideoSDKVideoHelper* video = video_sdk_obj->getVideoHelper();
IZoomVideoSDKShareHelper* share = video_sdk_obj->getShareHelper();
IZoomVideoSDKChatHelper* chat = video_sdk_obj->getChatHelper();
IZoomVideoSDKRecordingHelper* rec = video_sdk_obj->getRecordingHelper();
IZoomVideoSDKLiveStreamHelper* stream = video_sdk_obj->getLiveStreamHelper();
IZoomVideoSDKLiveTranscriptionHelper* transcription = video_sdk_obj->getLiveTranscriptionHelper();
```

**Key Insight**: Helpers control YOUR streams/actions. To receive others' data, you subscribe to their pipes/canvas.

---

## Step 2: Implement Delegate

The SDK communicates via callbacks. You implement delegate interfaces to receive events.

### Main Event Delegate

```cpp
class MyDelegate : public IZoomVideoSDKDelegate {
public:
    // Session events
    virtual void onSessionJoin() override { /* Session joined */ }
    virtual void onSessionLeave() override { /* Session left */ }
    virtual void onError(ZoomVideoSDKErrors errorCode, int detailErrorCode) override { /* Error occurred */ }
    
    // User events
    virtual void onUserJoin(IZoomVideoSDKUserHelper*, IVideoSDKVector<IZoomVideoSDKUser*>*) override { /* Users joined */ }
    virtual void onUserLeave(IZoomVideoSDKUserHelper*, IVideoSDKVector<IZoomVideoSDKUser*>*) override { /* Users left */ }
    
    // Video events
    virtual void onUserVideoStatusChanged(IZoomVideoSDKVideoHelper*, IVideoSDKVector<IZoomVideoSDKUser*>*) override { /* Video status changed */ }
    
    // Audio events
    virtual void onUserAudioStatusChanged(IZoomVideoSDKAudioHelper*, IVideoSDKVector<IZoomVideoSDKUser*>*) override { /* Audio status changed */ }
    virtual void onMixedAudioRawDataReceived(AudioRawData* data_) override { /* Mixed audio data */ }
    virtual void onOneWayAudioRawDataReceived(AudioRawData* data_, IZoomVideoSDKUser* pUser) override { /* Per-user audio */ }
    
    // Share events
    virtual void onUserShareStatusChanged(IZoomVideoSDKShareHelper*, IZoomVideoSDKUser*, IZoomVideoSDKShareAction*) override { /* Share status changed */ }
    
    // ... many more callbacks (see linux-reference.md for complete list)
};

// Register delegate (keep it alive for as long as it is registered)
video_sdk_obj->addListener(new MyDelegate());
```
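
Assuming the delegate callbacks are pure virtual, every one of them needs a body before the class can be instantiated. One way to keep feature code short is a no-op base class written once, as in this sketch. `ISessionEvents`, `NoOpSessionEvents`, `JoinCounter`, and `simulateSession` are hypothetical names standing in for the much larger SDK interface.

```cpp
#include <cassert>

// Hypothetical stand-in for a large, all-pure-virtual delegate interface.
class ISessionEvents {
public:
    virtual ~ISessionEvents() = default;
    virtual void onSessionJoin() = 0;
    virtual void onSessionLeave() = 0;
    virtual void onError(int errorCode, int detailErrorCode) = 0;
};

// Written once: gives every callback an empty body.
class NoOpSessionEvents : public ISessionEvents {
public:
    void onSessionJoin() override {}
    void onSessionLeave() override {}
    void onError(int, int) override {}
};

// Feature code overrides only the callbacks it cares about.
class JoinCounter : public NoOpSessionEvents {
public:
    void onSessionJoin() override { ++joins; }
    int joins = 0;
};

// Hypothetical driver that fires each callback once.
void simulateSession(ISessionEvents* listener) {
    assert(listener != nullptr);
    listener->onSessionJoin();
    listener->onError(0, 0);
    listener->onSessionLeave();
}
```

If an SDK upgrade adds callbacks, only the no-op base needs a new empty override.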

### Raw Data Delegates

For raw video/share data:

```cpp
class VideoDelegate : public IZoomVideoSDKRawDataPipeDelegate {
public:
    virtual void onRawDataFrameReceived(YUVRawDataI420* data) override {
        // Process YUV420 frame
        int width = data->GetStreamWidth();
        int height = data->GetStreamHeight();
        char* yBuffer = data->GetYBuffer();
        char* uBuffer = data->GetUBuffer();
        char* vBuffer = data->GetVBuffer();
    }
    
    virtual void onRawDataStatusChanged(RawDataStatus status) override {
        // Video on/off
    }
};
```
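
To use the three buffers you need their sizes: in I420 the Y plane has one byte per pixel, and U and V are each subsampled by two in both directions. A minimal sketch of a deep copy, assuming tightly packed planes (no row padding); `I420Frame`, `lumaSize`, `chromaSize`, and `copyFrame` are hypothetical helper names.

```cpp
#include <cassert>
#include <cstddef>
#include <vector>

// Hypothetical owned copy of one frame.
struct I420Frame {
    int width = 0;
    int height = 0;
    std::vector<char> y, u, v;
};

// Y plane: one byte per pixel.
inline std::size_t lumaSize(int width, int height) {
    return static_cast<std::size_t>(width) * height;
}

// U or V plane: half width x half height, rounded up for odd dimensions.
inline std::size_t chromaSize(int width, int height) {
    return static_cast<std::size_t>((width + 1) / 2) * ((height + 1) / 2);
}

// Assumption: planes are tightly packed (stride equals plane width).
I420Frame copyFrame(const char* y, const char* u, const char* v, int width, int height) {
    assert(y && u && v && width > 0 && height > 0);
    I420Frame frame;
    frame.width = width;
    frame.height = height;
    frame.y.assign(y, y + lumaSize(width, height));
    frame.u.assign(u, u + chromaSize(width, height));
    frame.v.assign(v, v + chromaSize(width, height));
    return frame;
}
```

At 1280x720 this gives 921,600 luma bytes plus two 230,400-byte chroma planes, or 1,382,400 bytes per frame.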

For virtual audio mic:

```cpp
class VirtualMic : public IZoomVideoSDKVirtualAudioMic {
public:
    virtual void onMicInitialize(IZoomVideoSDKAudioSender* sender) override {
        audio_sender_ = sender;  // Store for sending
    }
    
    virtual void onMicStartSend() override {
        // Start sending audio frames
    }
    
    virtual void onMicStopSend() override { /* Stop sending */ }
    virtual void onMicUninitialized() override { audio_sender_ = nullptr; }
    
private:
    IZoomVideoSDKAudioSender* audio_sender_ = nullptr;
};
```
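
The four mic callbacks describe a lifecycle: the sender exists between initialize and uninitialize, and should only be used between start and stop. If audio is produced on a worker thread (an assumption about your design), that state needs a lock. A sketch with hypothetical `FakeAudioSender` and `MicGate` types:

```cpp
#include <cassert>
#include <mutex>

// Hypothetical stand-in for the SDK's audio sender.
struct FakeAudioSender {
    int calls = 0;
    void Send(char*, unsigned int, int) { ++calls; }
};

// Hypothetical gate: forwards audio only while sending is allowed.
class MicGate {
public:
    void onInitialize(FakeAudioSender* sender) {
        assert(sender != nullptr);
        std::lock_guard<std::mutex> lock(mutex_);
        sender_ = sender;
    }
    void onStartSend() {
        std::lock_guard<std::mutex> lock(mutex_);
        sending_ = true;
    }
    void onStopSend() {
        std::lock_guard<std::mutex> lock(mutex_);
        sending_ = false;
    }
    void onUninitialized() {
        std::lock_guard<std::mutex> lock(mutex_);
        sending_ = false;
        sender_ = nullptr;
    }

    // Called from the producer thread; returns false if the data was dropped.
    bool trySend(char* data, unsigned int length, int sampleRate) {
        std::lock_guard<std::mutex> lock(mutex_);
        if (!sending_ || sender_ == nullptr) return false;
        sender_->Send(data, length, sampleRate);
        return true;
    }

private:
    std::mutex mutex_;
    FakeAudioSender* sender_ = nullptr;
    bool sending_ = false;
};
```

Holding the lock during `Send` keeps the pointer from being cleared mid-call. The same gate fits a virtual video source.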

For virtual video source:

```cpp
class VirtualVideo : public IZoomVideoSDKVideoSource {
public:
    virtual void onInitialize(IZoomVideoSDKVideoSender* sender,
                             IVideoSDKVector<VideoSourceCapability>* caps,
                             VideoSourceCapability& suggest) override {
        video_sender_ = sender;  // Store for sending
    }
    
    virtual void onStartSend() override {
        // Start sending video frames
    }
    
    virtual void onStopSend() override { /* Stop sending */ }
    virtual void onPropertyChange(...) override { /* Resolution changed */ }
    virtual void onUninitialized() override { video_sender_ = nullptr; }
    
private:
    IZoomVideoSDKVideoSender* video_sender_ = nullptr;
};
```

---

## Step 3: Subscribe & Use

### Pattern A: Control YOUR streams (via Helpers)

```cpp
// Start YOUR audio
IZoomVideoSDKAudioHelper* audio = video_sdk_obj->getAudioHelper();
audio->startAudio();
audio->muteAudio(true);

// Start YOUR video
IZoomVideoSDKVideoHelper* video = video_sdk_obj->getVideoHelper();
video->startVideo();
video->stopVideo();

// Start YOUR screen share
IZoomVideoSDKShareHelper* share = video_sdk_obj->getShareHelper();
share->startShare();
share->stopShare();
```

### Pattern B: Receive data from OTHERS (via Pipes)

```cpp
// Subscribe to remote user's video
IZoomVideoSDKUser* user = /* get from onUserJoin */;
IZoomVideoSDKRawDataPipe* pipe = user->GetVideoPipe();
pipe->subscribe(ZoomVideoSDKResolution_720P, videoDelegate);

// Subscribe to remote user's share
IZoomVideoSDKRawDataPipe* sharePipe = user->GetSharePipe();
sharePipe->subscribe(ZoomVideoSDKResolution_720P, shareDelegate);
```
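
The frame callback receives only the frame, not the user it came from, so one delegate per user is a simple way to keep streams apart. This sketch tracks those delegates, ignores duplicate subscriptions, and detaches before freeing. `FakePipe`, `FrameSink`, and `Subscriptions` are hypothetical, and the pipe is assumed to still be valid when `remove` runs.

```cpp
#include <cassert>
#include <cstddef>
#include <map>
#include <memory>
#include <set>
#include <string>
#include <utility>

// Hypothetical per-user delegate: remembers whose frames it receives.
struct FrameSink {
    explicit FrameSink(std::string id) : userId(std::move(id)) {}
    std::string userId;
};

// Hypothetical stand-in for a raw data pipe.
struct FakePipe {
    std::set<FrameSink*> sinks;
    void subscribe(FrameSink* s) { sinks.insert(s); }
    void unsubscribe(FrameSink* s) { sinks.erase(s); }
};

class Subscriptions {
public:
    // Returns false if this user is already subscribed.
    bool add(const std::string& userId, FakePipe* pipe) {
        assert(pipe != nullptr);
        if (entries_.count(userId) != 0) return false;
        Entry entry{pipe, std::make_unique<FrameSink>(userId)};
        pipe->subscribe(entry.sink.get());
        entries_.emplace(userId, std::move(entry));
        return true;
    }

    // Detach first, then free, so the pipe never holds a dangling pointer.
    // Assumption: the pipe is still valid at this point.
    void remove(const std::string& userId) {
        auto it = entries_.find(userId);
        if (it == entries_.end()) return;
        it->second.pipe->unsubscribe(it->second.sink.get());
        entries_.erase(it);
    }

    std::size_t size() const { return entries_.size(); }

private:
    struct Entry {
        FakePipe* pipe;
        std::unique_ptr<FrameSink> sink;
    };
    std::map<std::string, Entry> entries_;
};
```

In a bot, `add` would map to `onUserJoin` and `remove` to `onUserLeave`.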

### Pattern C: Inject custom data (via Virtual Devices)

```cpp
// Set virtual mic BEFORE joining
session_context.virtualAudioMic = new VirtualMic();
session_context.audioOption.connect = true;
session_context.audioOption.mute = false;

// Set virtual video source BEFORE joining
session_context.externalVideoSource = new VirtualVideo();

// Join session
video_sdk_obj->joinSession(session_context);

// Send data in onStartSend callbacks
// For audio: audio_sender_->Send(data, len, sampleRate);
// For video: video_sender_->sendVideoFrame(y, u, v, w, h, 0, rotation);
```
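
A solid-color frame is a quick way to check that a virtual video source is wired up before adding a real decoder. This sketch builds one contiguous I420 buffer and records the plane offsets, so it can be handed over either whole or plane by plane. `I420Buffer` and `makeSolidFrame` are hypothetical names, and even dimensions are assumed.

```cpp
#include <cassert>
#include <cstddef>
#include <vector>

// Hypothetical frame container: Y plane, then U plane, then V plane.
struct I420Buffer {
    int width = 0;
    int height = 0;
    std::size_t uOffset = 0;  // start of the U plane in bytes
    std::size_t vOffset = 0;  // start of the V plane in bytes
    std::vector<unsigned char> bytes;
};

// Assumption: width and height are positive and even.
I420Buffer makeSolidFrame(int width, int height,
                          unsigned char y, unsigned char u, unsigned char v) {
    assert(width > 0 && height > 0 && width % 2 == 0 && height % 2 == 0);
    const std::size_t luma = static_cast<std::size_t>(width) * height;
    const std::size_t chroma = luma / 4;  // half width x half height

    I420Buffer frame;
    frame.width = width;
    frame.height = height;
    frame.uOffset = luma;
    frame.vOffset = luma + chroma;
    frame.bytes.assign(luma, y);
    frame.bytes.insert(frame.bytes.end(), chroma, u);
    frame.bytes.insert(frame.bytes.end(), chroma, v);
    return frame;
}
```

With limited-range YUV, `makeSolidFrame(1280, 720, 16, 128, 128)` is black; raising the Y value gives shades of gray.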

---

## Common Patterns

### Pattern: Session Join

```cpp
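// 1. Get SDK singleton and initialize it (required before joinSession)
IZoomVideoSDK* sdk = CreateZoomVideoSDKObj();
ZoomVideoSDKInitParams init_params;
init_params.domain = "https://zoom.us";
sdk->initialize(init_params);

// 2. Implement delegate
sdk->addListener(new MyDelegate());

// 3. Configure and join
ZoomVideoSDKSessionContext ctx;
ctx.sessionName = "my-session";
ctx.userName = "Linux Bot";
ctx.token = "jwt-token";  // placeholder: replace with your JWT
ctx.audioOption.connect = true;
ctx.audioOption.mute = false;
ctx.videoOption.localVideoOn = false;

// For headless: add virtual speaker
// (VirtualSpeaker is your IZoomVideoSDKVirtualAudioSpeaker implementation)
ctx.virtualAudioSpeaker = new VirtualSpeaker();

// The join result arrives asynchronously via onSessionJoin or onError
IZoomVideoSDKSession* session = sdk->joinSession(ctx);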
```

### Pattern: Raw Video Capture

```cpp
// 1. Create delegate
class VideoCapture : public IZoomVideoSDKRawDataPipeDelegate {
    void onRawDataFrameReceived(YUVRawDataI420* data) override {
        // Save to file or process
    }
};

// 2. In onUserJoin or onUserVideoStatusChanged
IZoomVideoSDKUser* user = /* from callback */;
IZoomVideoSDKRawDataPipe* pipe = user->GetVideoPipe();
pipe->subscribe(ZoomVideoSDKResolution_720P, new VideoCapture());
```
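
For the "save to file" step, a raw `.yuv` file is just frames written back to back with no header, so every frame must have the same size. A minimal sketch that locks onto the first resolution and skips frames that differ, assuming tightly packed planes; `YuvWriter` and `writeTwoFrames` are hypothetical names.

```cpp
#include <cassert>
#include <ostream>
#include <sstream>
#include <string>

// Hypothetical writer: appends Y, U, V planes to any output stream.
class YuvWriter {
public:
    explicit YuvWriter(std::ostream& out) : out_(out) {}

    // Returns false if the frame was skipped or the write failed.
    // Assumption: planes are tightly packed (no row padding).
    bool append(const char* y, const char* u, const char* v, int width, int height) {
        assert(y && u && v && width > 0 && height > 0);
        if (width_ == 0) {  // first frame fixes the file's resolution
            width_ = width;
            height_ = height;
        }
        if (width != width_ || height != height_) return false;

        const std::streamsize luma = static_cast<std::streamsize>(width) * height;
        const std::streamsize chroma =
            static_cast<std::streamsize>((width + 1) / 2) * ((height + 1) / 2);
        out_.write(y, luma);
        out_.write(u, chroma);
        out_.write(v, chroma);
        return static_cast<bool>(out_);
    }

private:
    std::ostream& out_;
    int width_ = 0;
    int height_ = 0;
};

// Usage: two 4x2 frames written to an in-memory stream.
std::string writeTwoFrames() {
    const std::string y(8, 'Y'), u(2, 'U'), v(2, 'V');
    std::ostringstream out;
    YuvWriter writer(out);
    writer.append(y.data(), u.data(), v.data(), 4, 2);
    writer.append(y.data(), u.data(), v.data(), 4, 2);
    return out.str();
}
```

For a real file, pass a `std::ofstream` opened with `std::ios::binary`. A 720p capture can then be inspected with `ffplay -f rawvideo -pixel_format yuv420p -video_size 1280x720 capture.yuv` (the file name is illustrative).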

### Pattern: Virtual Audio Injection

```cpp
// 1. Implement virtual mic
class MyMic : public IZoomVideoSDKVirtualAudioMic {
    IZoomVideoSDKAudioSender* sender_;
    
    void onMicInitialize(IZoomVideoSDKAudioSender* sender) override {
        sender_ = sender;
    }
    
    void onMicStartSend() override {
        // Load PCM audio and send
        char* audioData = LoadPCMAudio();
        sender_->Send(audioData, length, 32000);
    }
};

// 2. Set before joining
session_context.virtualAudioMic = new MyMic();
```
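
A real microphone delivers audio in short, evenly spaced chunks, so a long clip is usually split rather than sent in one call. This sketch shows the byte arithmetic and the split, assuming 16-bit PCM; the 10 ms chunk length and the names `bytesPerChunk` and `sendInChunks` are illustrative assumptions, not SDK requirements.

```cpp
#include <algorithm>
#include <cassert>
#include <cstddef>
#include <functional>
#include <vector>

// Assumption: 16-bit samples (2 bytes per sample per channel).
std::size_t bytesPerChunk(int sampleRate, int channels, int chunkMs) {
    const std::size_t samples = static_cast<std::size_t>(sampleRate) * chunkMs / 1000;
    return samples * channels * 2;
}

// Hypothetical helper: passes the clip to `send` one chunk at a time and
// calls `pace` after each chunk. Returns the number of chunks sent.
std::size_t sendInChunks(std::vector<char>& pcm, std::size_t chunkBytes,
                         const std::function<void(char*, unsigned int)>& send,
                         const std::function<void()>& pace) {
    assert(chunkBytes > 0);
    std::size_t chunks = 0;
    for (std::size_t offset = 0; offset < pcm.size(); offset += chunkBytes) {
        const std::size_t n = std::min(chunkBytes, pcm.size() - offset);  // last chunk may be short
        send(pcm.data() + offset, static_cast<unsigned int>(n));
        pace();
        ++chunks;
    }
    return chunks;
}
```

At 32 kHz mono, 10 ms is 320 samples, or 640 bytes. Running the loop on a worker thread, with `pace` sleeping until the next 10 ms boundary, avoids blocking the SDK callback.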

### Pattern: Cloud Recording

```cpp
// 1. Get recording helper
IZoomVideoSDKRecordingHelper* rec = sdk->getRecordingHelper();

// 2. Check permissions
if (rec->canStartRecording() == ZoomVideoSDKErrors_Success) {
    // 3. Start recording
    rec->startCloudRecording();
}

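// Listen in delegate: this override goes inside your IZoomVideoSDKDelegate subclass
class RecordingDelegate : public IZoomVideoSDKDelegate {
    void onCloudRecordingStatus(RecordingStatus status,
                                IZoomVideoSDKRecordingConsentHandler* handler) override {
        if (status == Recording_Start) {
            printf("Recording started\n");
        }
    }
    // ... other required callbacks
};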
```

---

## Linux-Specific Patterns

### Pattern: Headless Linux (Docker/WSL)

**Problem**: Headless environments often have no physical audio devices.

**Solution**: Register a virtual audio speaker and a virtual mic in place of hardware.

```cpp
// Virtual speaker for receiving audio
class MySpeaker : public IZoomVideoSDKVirtualAudioSpeaker {
    void onVirtualSpeakerMixedAudioReceived(AudioRawData* data) override {
        // Process or discard audio
    }
    
    void onVirtualSpeakerOneWayAudioReceived(AudioRawData* data, IZoomVideoSDKUser* user) override {
        // Per-user audio
    }
    
    void onVirtualSpeakerSharedAudioReceived(AudioRawData* data) override {
        // Share audio
    }
};

// Virtual mic for sending audio
class MyMic : public IZoomVideoSDKVirtualAudioMic {
    IZoomVideoSDKAudioSender* sender_;
    
    void onMicInitialize(IZoomVideoSDKAudioSender* sender) override {
        sender_ = sender;
    }
    
    void onMicStartSend() override {
        // Send PCM audio
    }
    
    void onMicStopSend() override {}
    void onMicUninitialized() override { sender_ = nullptr; }
};

// Apply before joining
session_context.virtualAudioSpeaker = new MySpeaker();
session_context.virtualAudioMic = new MyMic();
session_context.audioOption.connect = true;
```
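
On a headless machine there is nothing to listen on, so saving what the virtual speaker receives as a WAV file is a practical way to check it. This sketch builds the standard 44-byte PCM WAV header, assuming the audio is 16-bit little-endian PCM; `makeWavHeader` and `putLE` are hypothetical helper names.

```cpp
#include <cassert>
#include <cstdint>
#include <string>

// Appends the low `bytes` bytes of `value` in little-endian order.
static void putLE(std::string& out, std::uint32_t value, int bytes) {
    for (int i = 0; i < bytes; ++i) {
        out.push_back(static_cast<char>((value >> (8 * i)) & 0xFF));
    }
}

// Hypothetical helper. Assumption: payload is 16-bit little-endian PCM.
std::string makeWavHeader(std::uint32_t dataBytes, std::uint32_t sampleRate,
                          std::uint32_t channels) {
    const std::uint32_t bitsPerSample = 16;
    const std::uint32_t blockAlign = channels * bitsPerSample / 8;

    std::string h;
    h += "RIFF";
    putLE(h, 36 + dataBytes, 4);           // file size minus the first 8 bytes
    h += "WAVE";
    h += "fmt ";
    putLE(h, 16, 4);                       // size of the fmt chunk
    putLE(h, 1, 2);                        // format tag 1 = PCM
    putLE(h, channels, 2);
    putLE(h, sampleRate, 4);
    putLE(h, sampleRate * blockAlign, 4);  // bytes per second
    putLE(h, blockAlign, 2);
    putLE(h, bitsPerSample, 2);
    h += "data";
    putLE(h, dataBytes, 4);
    assert(h.size() == 44);
    return h;
}
```

Since the total length is unknown while streaming, one approach is to write a placeholder header, append each buffer, then seek to the start and rewrite the header on close.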

### Pattern: Qt/GTK UI Integration

**Qt Pattern**:
```cpp
// Use Qt signals/slots with SDK callbacks
class QtVideoRenderer : public QWidget, public IZoomVideoSDKRawDataPipeDelegate {
    Q_OBJECT
signals:
    void frameReceived(QImage frame);
    
public:
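    void onRawDataFrameReceived(YUVRawDataI420* data) override {
        // ConvertYUVToRGB is your own helper; it must return a QImage that owns its pixels
        QImage img = ConvertYUVToRGB(data);
        
        // Safe from a non-GUI thread: Qt queues the call when the receiver lives in another thread
        emit frameReceived(img);
    }
    
    void onRawDataStatusChanged(RawDataStatus status) override { /* Video on/off */ }
};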

// In Qt widget
connect(renderer, &QtVideoRenderer::frameReceived, 
        this, [this](QImage img) {
    // Update UI on main thread
    videoLabel->setPixmap(QPixmap::fromImage(img));
});
```
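
`ConvertYUVToRGB` is left to the application. A minimal, Qt-free sketch of its core is below, using the common integer approximation of BT.601. Limited-range input, tightly packed planes, and the names `i420ToRgb` and `clampByte` are all assumptions; full-range or BT.709 video needs different coefficients.

```cpp
#include <cassert>
#include <cstddef>
#include <vector>

static unsigned char clampByte(int value) {
    return static_cast<unsigned char>(value < 0 ? 0 : (value > 255 ? 255 : value));
}

// Hypothetical helper. Assumptions: BT.601 limited range, no row padding.
// Returns packed RGB, 3 bytes per pixel.
std::vector<unsigned char> i420ToRgb(const unsigned char* yPlane, const unsigned char* uPlane,
                                     const unsigned char* vPlane, int width, int height) {
    assert(yPlane && uPlane && vPlane && width > 0 && height > 0);
    const int chromaWidth = (width + 1) / 2;
    std::vector<unsigned char> rgb;
    rgb.reserve(static_cast<std::size_t>(width) * height * 3);

    for (int row = 0; row < height; ++row) {
        for (int col = 0; col < width; ++col) {
            // Each U/V sample covers a 2x2 block of pixels.
            const int chromaIndex = (row / 2) * chromaWidth + col / 2;
            const int c = yPlane[row * width + col] - 16;
            const int d = uPlane[chromaIndex] - 128;
            const int e = vPlane[chromaIndex] - 128;
            rgb.push_back(clampByte((298 * c + 409 * e + 128) / 256));            // R
            rgb.push_back(clampByte((298 * c - 100 * d - 208 * e + 128) / 256));  // G
            rgb.push_back(clampByte((298 * c + 516 * d + 128) / 256));            // B
        }
    }
    return rgb;
}
```

The result can be wrapped with `QImage(rgb.data(), width, height, width * 3, QImage::Format_RGB888).copy()`, where `copy()` detaches the image from the temporary vector.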

**GTK Pattern**:
```cpp
// Use Glib main loop for thread safety
class GtkVideoRenderer : public IZoomVideoSDKRawDataPipeDelegate {
    void onRawDataFrameReceived(YUVRawDataI420* data) override {
        // Marshal to main thread
        g_idle_add([](gpointer user_data) {
            YUVRawDataI420* data = (YUVRawDataI420*)user_data;
            // Update GTK UI safely
            return G_SOURCE_REMOVE;
        }, data);
    }
};
```
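
Scheduling one idle callback per frame can build a backlog if the UI draws more slowly than frames arrive. One possible fix is a single-slot mailbox that keeps only the newest frame, sketched here with a hypothetical `LatestFrameSlot` class and a plain byte vector as the assumed frame copy.

```cpp
#include <cassert>
#include <mutex>
#include <utility>
#include <vector>

// Hypothetical single-slot mailbox between the SDK thread and the UI thread.
class LatestFrameSlot {
public:
    // Producer side. Replaces any frame the UI has not drawn yet.
    // Returns true only when the slot was empty, i.e. a UI callback should be scheduled.
    bool publish(std::vector<char> frame) {
        assert(!frame.empty());
        std::lock_guard<std::mutex> lock(mutex_);
        const bool wasEmpty = !pending_;
        frame_ = std::move(frame);
        pending_ = true;
        return wasEmpty;
    }

    // Consumer side. Returns false if there is nothing new to draw.
    bool take(std::vector<char>& out) {
        std::lock_guard<std::mutex> lock(mutex_);
        if (!pending_) return false;
        out.swap(frame_);
        pending_ = false;
        return true;
    }

private:
    std::mutex mutex_;
    std::vector<char> frame_;
    bool pending_ = false;
};
```

Call `g_idle_add` only when `publish` returns true, and call `take` inside the idle callback; at most one redraw is then queued at a time.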

---

## Key Insights

### 1. Helpers vs Pipes

| Component | Purpose | Example |
|-----------|---------|---------|
| **Helpers** | Control YOUR streams | `videoHelper->startVideo()` starts YOUR camera |
| **Pipes** | Receive OTHERS' streams | `user->GetVideoPipe()->subscribe()` receives their video |

### 2. Virtual Devices for Injection

To send custom audio/video, use virtual devices:
- `IZoomVideoSDKVirtualAudioMic` - Send custom audio
- `IZoomVideoSDKVirtualAudioSpeaker` - Receive audio (headless)
- `IZoomVideoSDKVideoSource` - Send custom video
- `IZoomVideoSDKShareSource` - Send custom share

Set these **before** joining session.

### 3. Memory Modes

Always use heap mode for raw data, and set it in the init params before calling `initialize()`:
```cpp
init_params.videoRawDataMemoryMode = ZoomVideoSDKRawDataMemoryModeHeap;
init_params.shareRawDataMemoryMode = ZoomVideoSDKRawDataMemoryModeHeap;
init_params.audioRawDataMemoryMode = ZoomVideoSDKRawDataMemoryModeHeap;
```
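
Reference counting matters when a buffer has to outlive its callback. `YUVRawDataI420` is reference counted through `CanAddRef()`, `AddRef()` and `Release()`, and an RAII holder keeps the `AddRef()` and `Release()` calls paired. `RefHold` and `FakeBuffer` are hypothetical.

```cpp
#include <cassert>
#include <utility>

// Hypothetical RAII holder for any type with CanAddRef()/AddRef()/Release().
template <typename T>
class RefHold {
public:
    // Holds nothing if the object refuses the reference.
    explicit RefHold(T* obj)
        : obj_(obj && obj->CanAddRef() && obj->AddRef() ? obj : nullptr) {}
    ~RefHold() {
        if (obj_) obj_->Release();
    }
    RefHold(const RefHold&) = delete;
    RefHold& operator=(const RefHold&) = delete;
    RefHold(RefHold&& other) noexcept : obj_(std::exchange(other.obj_, nullptr)) {}

    T* get() const { return obj_; }
    explicit operator bool() const { return obj_ != nullptr; }

private:
    T* obj_;
};

// Hypothetical mock for testing RefHold.
struct FakeBuffer {
    explicit FakeBuffer(bool canRetain) : retainable(canRetain) {}
    bool CanAddRef() { return retainable; }
    bool AddRef() {
        if (!retainable) return false;
        ++refs;
        return true;
    }
    int Release() {
        assert(refs > 0);
        return --refs;
    }
    bool retainable;
    int refs = 1;  // the reference held by the producer
};
```

If the holder comes back empty, fall back to copying the data inside the callback.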

### 4. Qt5 Dependencies

The SDK requires Qt5 libraries, which are bundled in the SDK package:
- Copy from SDK `samples/qt_libs/Qt/lib/`
- Create symlinks for versioned libraries
- See [Qt Dependencies Guide](../troubleshooting/qt-dependencies.md)

### 5. PulseAudio for Audio

Raw audio features on Linux require PulseAudio and a `zoomus.conf` entry (the first `echo` overwrites any existing `~/.config/zoomus.conf`):
```bash
sudo apt install -y pulseaudio
mkdir -p ~/.config
echo "[General]" > ~/.config/zoomus.conf
echo "system.audio.type=default" >> ~/.config/zoomus.conf
```

---

## Complete Example

```cpp
#include "zoom_video_sdk_api.h"
#include "zoom_video_sdk_interface.h"
#include "zoom_video_sdk_delegate_interface.h"

USING_ZOOM_VIDEO_SDK_NAMESPACE

class BotDelegate : public IZoomVideoSDKDelegate {
    void onSessionJoin() override {
        printf("Joined session!\n");
        
        // Start audio
        IZoomVideoSDKAudioHelper* audio = video_sdk_obj->getAudioHelper();
        audio->startAudio();
        audio->subscribe();  // For raw audio callbacks
    }
    
    void onUserJoin(IZoomVideoSDKUserHelper*, IVideoSDKVector<IZoomVideoSDKUser*>* users) override {
        for (int i = 0; i < users->GetCount(); i++) {
            IZoomVideoSDKUser* user = users->GetItem(i);
            
            // Subscribe to video
            IZoomVideoSDKRawDataPipe* pipe = user->GetVideoPipe();
            pipe->subscribe(ZoomVideoSDKResolution_720P, videoDelegate);
        }
    }
    
    void onMixedAudioRawDataReceived(AudioRawData* data) override {
        // Process audio
        char* buffer = data->GetBuffer();
        unsigned int len = data->GetBufferLen();
        unsigned int sampleRate = data->GetSampleRate();
    }
    
    // ... implement all other required callbacks
};

int main() {
    // 1. Create SDK
    IZoomVideoSDK* sdk = CreateZoomVideoSDKObj();
    
    // 2. Initialize
    ZoomVideoSDKInitParams init_params;
    init_params.domain = "https://zoom.us";
    init_params.enableLog = true;
    init_params.logFilePrefix = "bot";
    init_params.videoRawDataMemoryMode = ZoomVideoSDKRawDataMemoryModeHeap;
    init_params.shareRawDataMemoryMode = ZoomVideoSDKRawDataMemoryModeHeap;
    init_params.audioRawDataMemoryMode = ZoomVideoSDKRawDataMemoryModeHeap;
    
    sdk->initialize(init_params);
    
    // 3. Add delegate
    sdk->addListener(new BotDelegate());
    
    // 4. Join session
    ZoomVideoSDKSessionContext ctx;
    ctx.sessionName = "my-session";
    ctx.userName = "Linux Bot";
    ctx.token = "jwt-token";
    ctx.audioOption.connect = true;
    ctx.audioOption.mute = false;
    ctx.videoOption.localVideoOn = false;
    
    // For headless
    ctx.virtualAudioSpeaker = new VirtualSpeaker();
    
    IZoomVideoSDKSession* session = sdk->joinSession(ctx);
    
    // Keep running
    while (running) {
        std::this_thread::sleep_for(std::chrono::milliseconds(100));
    }
    
    // Cleanup
    sdk->leaveSession(false);
    sdk->cleanup();
    DestroyZoomVideoSDKObj();
    
    return 0;
}
```

---

## Next Steps

- **[Singleton Hierarchy](singleton-hierarchy.md)** - Navigate the 5-level SDK structure
- **[Session Join Pattern](../examples/session-join-pattern.md)** - Complete working session join
- **[Raw Video Capture](../examples/raw-video-capture.md)** - Capture YUV420 frames
- **[Raw Audio Capture](../examples/raw-audio-capture.md)** - Capture PCM audio
- **[Virtual Audio/Video](../examples/virtual-audio-video.md)** - Inject custom media

