# Singleton Hierarchy - Complete SDK Navigation Map

## 5-Level SDK Navigation

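The Zoom Video SDK for Linux follows a hierarchical singleton pattern: one root object (`IZoomVideoSDK`) hands out the session and the feature helpers, and the session in turn hands out users and their raw data pipes. Once you know which level owns a feature, you know which chain of getters reaches it.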

```
Level 1: SDK Singleton
    └─ IZoomVideoSDK (CreateZoomVideoSDKObj)
        │
        ├─ Level 2: Session Info
        │   └─ IZoomVideoSDKSession (via getSessionInfo)
        │       └─ Level 3: Users
        │           └─ IZoomVideoSDKUser[] (via getMyself, getAllUsers, getRemoteUsers)
        │               └─ Level 4: User Pipes
        │                   ├─ IZoomVideoSDKRawDataPipe (via GetVideoPipe)
        │                   └─ IZoomVideoSDKRawDataPipe (via GetSharePipe)
        │
        └─ Level 2: Feature Helpers
            ├─ IZoomVideoSDKAudioHelper (getAudioHelper)
            ├─ IZoomVideoSDKVideoHelper (getVideoHelper)
            ├─ IZoomVideoSDKShareHelper (getShareHelper)
            ├─ IZoomVideoSDKChatHelper (getChatHelper)
            ├─ IZoomVideoSDKRecordingHelper (getRecordingHelper)
            ├─ IZoomVideoSDKLiveStreamHelper (getLiveStreamHelper)
            ├─ IZoomVideoSDKLiveTranscriptionHelper (getLiveTranscriptionHelper)
            ├─ IZoomVideoSDKCmdChannel (getCmdChannel)
            ├─ IZoomVideoSDKPhoneHelper (getPhoneHelper)
            ├─ IZoomVideoSDKCRCHelper (getCRCHelper)
            ├─ IZoomVideoSDKWhiteboardHelper (getWhiteboardHelper)
            ├─ IZoomVideoSDKSubSessionHelper (getSubSessionHelper)
            └─ Settings Helpers
                ├─ IZoomVideoSDKAudioSettingHelper (getAudioSettingHelper)
                ├─ IZoomVideoSDKVideoSettingHelper (getVideoSettingHelper)
                └─ IZoomVideoSDKShareSettingHelper (getShareSettingHelper)
```

---

## Level 1: SDK Singleton

**Entry Point**: Every other object in the hierarchy is reached through this one.

```cpp
// Create SDK object
IZoomVideoSDK* video_sdk_obj = CreateZoomVideoSDKObj();

// Initialize
ZoomVideoSDKInitParams init_params;
init_params.domain = "https://zoom.us";
init_params.enableLog = true;
init_params.logFilePrefix = "bot";
init_params.videoRawDataMemoryMode = ZoomVideoSDKRawDataMemoryModeHeap;
init_params.shareRawDataMemoryMode = ZoomVideoSDKRawDataMemoryModeHeap;
init_params.audioRawDataMemoryMode = ZoomVideoSDKRawDataMemoryModeHeap;

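ZoomVideoSDKErrors initResult = video_sdk_obj->initialize(init_params);
if (initResult != ZoomVideoSDKErrors_Success) {
    // Initialization failed: handle the error and skip the calls below
}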

// Join session
ZoomVideoSDKSessionContext ctx;
ctx.sessionName = "my-session";
ctx.userName = "Bot";
ctx.token = "jwt-token";

IZoomVideoSDKSession* session = video_sdk_obj->joinSession(ctx);

// Cleanup (reverse order of setup)
video_sdk_obj->leaveSession(false);  // false: leave without ending the session for others
video_sdk_obj->cleanup();
DestroyZoomVideoSDKObj();
```

**Key Methods**:
- `initialize()` - Must be called before any other SDK operations
- `joinSession()` - Join or create a session
- `leaveSession(bool endSession)` - Leave session (host can end for all)
- `cleanup()` - Release SDK resources
- `addListener()` / `removeListener()` - Register / unregister event callbacks
- `isInSession()` - Check if currently in a session
- `getSessionInfo()` - Access Level 2A: Session Info
- `get*Helper()` - Access Level 2B: Feature Helpers
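
The ordering rules in this list (initialize first, leave before cleanup) fit a scope guard. This is a minimal sketch, assuming a hypothetical `FakeSdk` stand-in with simplified signatures that only records call order, and a hypothetical `SdkScope` wrapper. Neither is part of the SDK.

```cpp
#include <string>
#include <vector>

// Hypothetical stand-in for IZoomVideoSDK (simplified signatures, records calls).
struct FakeSdk {
    std::vector<std::string> calls;
    bool inSession = false;
    bool initialize() { calls.push_back("initialize"); return true; }
    bool joinSession() { calls.push_back("joinSession"); inSession = true; return true; }
    bool isInSession() const { return inSession; }
    void leaveSession(bool /*endSession*/) { calls.push_back("leaveSession"); inSession = false; }
    void cleanup() { calls.push_back("cleanup"); }
};

// Hypothetical guard: initializes on construction, tears down on destruction.
class SdkScope {
public:
    explicit SdkScope(FakeSdk& sdk) : sdk_(sdk), ready_(sdk.initialize()) {}

    ~SdkScope() {
        if (!ready_) return;                               // nothing to release
        if (sdk_.isInSession()) sdk_.leaveSession(false);  // leave only if joined
        sdk_.cleanup();
    }

    SdkScope(const SdkScope&) = delete;
    SdkScope& operator=(const SdkScope&) = delete;

    // Refuses to join when initialization failed.
    bool join() { return ready_ && sdk_.joinSession(); }

private:
    FakeSdk& sdk_;
    bool ready_;
};
```

Because teardown lives in the destructor, early returns and exceptions still leave the session before releasing resources.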

---

## Level 2A: Session Info

**Purpose**: Access session-level information and users.

```cpp
IZoomVideoSDKSession* session = video_sdk_obj->getSessionInfo();
```

**Key Methods**:
```cpp
// Current user
IZoomVideoSDKUser* myself = session->getMyself();

// All users (including self)
IVideoSDKVector<IZoomVideoSDKUser*>* all = session->getAllUsers();

// Remote users only (excluding self)
IVideoSDKVector<IZoomVideoSDKUser*>* remote = session->getRemoteUsers();

// Session info
const char* sessionName = session->getSessionName();
const char* sessionID = session->getSessionID();
const char* sessionPassword = session->getSessionPassword();
const char* sessionHost = session->getSessionHost();
```
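
The user lists come back as `IVideoSDKVector` pointers accessed through `GetCount()` and `GetItem()`. Copying one into a `std::vector` gives range-based loops and a single place for the null check. A minimal sketch, assuming the list pointer may be null; `toStdVector` and the `FakeVector` stand-in are hypothetical.

```cpp
#include <cstddef>
#include <vector>

// Hypothetical stand-in exposing the same two accessors as IVideoSDKVector.
template <typename T>
struct FakeVector {
    std::vector<T> items;
    int GetCount() { return static_cast<int>(items.size()); }
    T GetItem(int index) { return items[static_cast<std::size_t>(index)]; }
};

// Hypothetical helper: copies the elements out; a null list yields an empty vector.
template <typename T, typename SdkVector>
std::vector<T> toStdVector(SdkVector* list) {
    std::vector<T> result;
    if (list == nullptr) return result;  // assumption: the SDK may return null
    const int count = list->GetCount();
    for (int i = 0; i < count; ++i) {
        result.push_back(list->GetItem(i));
    }
    return result;
}
```

With SDK types the call would look like `toStdVector<IZoomVideoSDKUser*>(session->getRemoteUsers())`. Only the pointers are copied, not the user objects, so avoid keeping them after a user leaves.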

---

## Level 2B: Feature Helpers

Feature helpers control YOUR streams and actions. They do NOT control other users' streams.

### Audio Helper

**Purpose**: Control YOUR audio (mic, speaker, mute).

```cpp
IZoomVideoSDKAudioHelper* audio = video_sdk_obj->getAudioHelper();

// Start/stop your audio
audio->startAudio();
audio->stopAudio();

// Mute/unmute yourself
audio->muteAudio(true);
audio->unmuteAudio();

// Subscribe to raw audio callbacks
audio->subscribe();
audio->unSubscribe();

// Device management
IVideoSDKVector<IZoomVideoSDKMicDevice*>* mics = audio->getMicList();
IVideoSDKVector<IZoomVideoSDKSpeakerDevice*>* speakers = audio->getSpeakerList();
audio->selectMic(deviceID);
audio->selectSpeaker(deviceID);
```

**Key Insight**: To receive others' audio, subscribe via `subscribe()` and implement audio callbacks in `IZoomVideoSDKDelegate`.
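
Inside an audio callback you typically get a byte buffer and a length. This sketch turns such a buffer into a peak level; the samples are signed 16-bit little-endian PCM. `peakAmplitude` is a hypothetical helper.

```cpp
#include <algorithm>
#include <cstddef>
#include <cstdint>
#include <cstdlib>

// Hypothetical helper. The buffer holds signed 16-bit little-endian PCM.
// Returns the largest absolute sample value (0 for an empty or null buffer).
int peakAmplitude(const char* buffer, std::size_t lengthBytes) {
    int peak = 0;
    if (buffer == nullptr) return peak;
    // Step two bytes at a time; a trailing odd byte is ignored.
    for (std::size_t i = 0; i + 1 < lengthBytes; i += 2) {
        const unsigned lo = static_cast<unsigned char>(buffer[i]);
        const unsigned hi = static_cast<unsigned char>(buffer[i + 1]);
        const std::int16_t sample = static_cast<std::int16_t>(lo | (hi << 8));  // low byte first
        // Widen to int before abs() so -32768 does not overflow.
        peak = std::max(peak, std::abs(static_cast<int>(sample)));
    }
    return peak;
}
```

Called from the per-user audio callback, a threshold on this value gives a rough "who is speaking" signal.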

### Video Helper

**Purpose**: Control YOUR video (camera).

```cpp
IZoomVideoSDKVideoHelper* video = video_sdk_obj->getVideoHelper();

// Start/stop your video
video->startVideo();
video->stopVideo();

// Camera management
IVideoSDKVector<IZoomVideoSDKCameraDevice*>* cameras = video->getCameraList();
video->selectCamera(deviceID);

// Video settings
video->rotateMyVideo(90);  // 0, 90, 180, 270
```

**Key Insight**: To receive another user's video, subscribe to the pipe returned by that user's `GetVideoPipe()`.
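
Since each remote user has a separate pipe, a bot usually needs to remember whom it has already subscribed to. A minimal sketch, assuming hypothetical `FakeUser` and `FakePipe` stand-ins (the real `subscribe()` also takes a resolution and a delegate) and a hypothetical `RemoteVideoTracker` class.

```cpp
#include <unordered_set>

// Hypothetical stand-ins with simplified signatures.
struct FakePipe {
    int subscribeCount = 0;
    bool subscribe() { ++subscribeCount; return true; }
};

struct FakeUser {
    FakePipe pipe;
    FakePipe* GetVideoPipe() { return &pipe; }
};

// Hypothetical helper: subscribes to each user's video pipe at most once.
class RemoteVideoTracker {
public:
    // Returns true if the user is subscribed after the call.
    bool ensureSubscribed(FakeUser* user) {
        if (user == nullptr) return false;
        if (subscribed_.count(user) > 0) return true;  // already subscribed
        FakePipe* pipe = user->GetVideoPipe();
        if (pipe == nullptr || !pipe->subscribe()) return false;
        subscribed_.insert(user);
        return true;
    }

    // Call when the user leaves so a stale pointer is not kept.
    void forget(FakeUser* user) { subscribed_.erase(user); }

private:
    std::unordered_set<FakeUser*> subscribed_;
};
```

Making the call idempotent lets you invoke it from several events without stacking duplicate subscriptions.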

### Share Helper

**Purpose**: Control YOUR screen share.

```cpp
IZoomVideoSDKShareHelper* share = video_sdk_obj->getShareHelper();

// Start/stop screen share
share->startShare();
share->stopShare();

// Custom share source
IZoomVideoSDKShareSource* source = new MyShareSource();
share->startSharingExternalSource(source);

// Share status
bool isSharing = share->isSharingOut();
bool canShare = share->isSharingOut() == false;
```

**Key Insight**: To receive another user's share, subscribe to the pipe returned by that user's `GetSharePipe()`.

### Chat Helper

**Purpose**: Send/receive chat messages.

```cpp
IZoomVideoSDKChatHelper* chat = video_sdk_obj->getChatHelper();

// Send messages
chat->sendChatToAll("Hello everyone!");
chat->sendChatToUser(user, "Private message");

// Delete messages (host only)
chat->deleteChatMessage(messageID);

// Check privileges
ZoomVideoSDKChatPrivilegeType priv = chat->getChatPrivilege();
```

**Receive**: Implement `onChatNewMessageNotify()` in delegate.
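
Combining the two directions, a bot can answer in the same scope a message arrived in. A minimal sketch, assuming your callback can extract the sender, the text, and whether the message went to everyone; `handleChat`, the `!ping` command, and the `Fake*` stand-ins are hypothetical.

```cpp
#include <string>
#include <vector>

// Hypothetical stand-ins; the chat helper records what would be sent.
struct FakeUser {
    std::string name;
};

struct FakeChatHelper {
    std::vector<std::string> sent;
    void sendChatToAll(const char* text) { sent.push_back(std::string("all:") + text); }
    void sendChatToUser(FakeUser* user, const char* text) {
        sent.push_back(user->name + ":" + text);
    }
};

// Hypothetical handler, meant to be called from onChatNewMessageNotify().
void handleChat(FakeChatHelper& chat, FakeUser* myself, FakeUser* sender,
                const std::string& text, bool sentToAll) {
    // Skip our own messages so the bot cannot reply to itself.
    if (sender == nullptr || sender == myself) return;
    if (text != "!ping") return;

    if (sentToAll) {
        chat.sendChatToAll("pong");           // public message, public reply
    } else {
        chat.sendChatToUser(sender, "pong");  // private message, private reply
    }
}
```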

### Recording Helper

**Purpose**: Cloud recording control.

```cpp
IZoomVideoSDKRecordingHelper* rec = video_sdk_obj->getRecordingHelper();

// Check permissions
ZoomVideoSDKErrors canRecord = rec->canStartRecording();

if (canRecord == ZoomVideoSDKErrors_Success) {
    // Start recording
    rec->startCloudRecording();
}

// Stop recording
rec->stopCloudRecording();

// Pause/resume
rec->pauseCloudRecording();
rec->resumeCloudRecording();

// Check status
bool isRecording = rec->isCloudRecording();
```

**Receive status**: Implement `onCloudRecordingStatus()` in delegate.
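
One way to use the status callback is to treat it as the source of truth and choose the next helper call from the last reported state. A minimal sketch, assuming a hypothetical three-value `RecState` enum that you map the SDK's status onto; `FakeRecordingHelper` and `RecordingController` are also hypothetical.

```cpp
#include <string>

// Hypothetical enum: map the status from onCloudRecordingStatus() onto it.
enum class RecState { Stopped, Recording, Paused };

// Hypothetical stand-in that remembers the last call made.
struct FakeRecordingHelper {
    std::string lastCall;
    void pauseCloudRecording() { lastCall = "pause"; }
    void resumeCloudRecording() { lastCall = "resume"; }
};

class RecordingController {
public:
    explicit RecordingController(FakeRecordingHelper& helper) : helper_(helper) {}

    // Only the status callback updates the state; sending a request does not.
    void onStatus(RecState state) { state_ = state; }

    // Returns false when there is no recording to pause or resume.
    bool togglePause() {
        switch (state_) {
            case RecState::Recording: helper_.pauseCloudRecording(); return true;
            case RecState::Paused: helper_.resumeCloudRecording(); return true;
            case RecState::Stopped: return false;
        }
        return false;
    }

private:
    FakeRecordingHelper& helper_;
    RecState state_ = RecState::Stopped;
};
```

Tracking the reported state keeps the controller correct even when a request fails or another participant changes the recording.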

### Live Stream Helper

**Purpose**: RTMP live streaming.

```cpp
IZoomVideoSDKLiveStreamHelper* stream = video_sdk_obj->getLiveStreamHelper();

// Check permissions
ZoomVideoSDKErrors canStream = stream->canStartLiveStream();

if (canStream == ZoomVideoSDKErrors_Success) {
    // Start live stream
    stream->startLiveStream("rtmp://...", "stream-key", "broadcast-url");
}

// Stop stream
stream->stopLiveStream();

// Check status
bool isStreaming = stream->isInLiveStreamingMode();
```

**Receive status**: Implement `onLiveStreamStatusChanged()` in delegate.
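
The permission check can be paired with a cheap input check so obvious configuration mistakes fail before the SDK is called. A minimal sketch for a target that uses an `rtmp://` URL; `startStreamIfAllowed` and the `FakeLiveStreamHelper` stand-in (which returns `bool` instead of `ZoomVideoSDKErrors`) are hypothetical.

```cpp
#include <string>

// Hypothetical stand-in; returns bool where the SDK returns an error code.
struct FakeLiveStreamHelper {
    bool allowed = true;
    bool started = false;
    bool canStartLiveStream() const { return allowed; }
    bool startLiveStream(const char*, const char*, const char*) {
        started = true;
        return true;
    }
};

// Hypothetical helper. Accepts rtmp:// targets.
bool startStreamIfAllowed(FakeLiveStreamHelper& stream, const std::string& url,
                          const std::string& key, const std::string& broadcastUrl) {
    // rfind(prefix, 0) == 0 is a starts-with test.
    const bool isRtmp = url.rfind("rtmp://", 0) == 0;
    if (!isRtmp || key.empty()) return false;
    if (!stream.canStartLiveStream()) return false;
    return stream.startLiveStream(url.c_str(), key.c_str(), broadcastUrl.c_str());
}
```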

### Live Transcription Helper

**Purpose**: Real-time speech-to-text.

```cpp
IZoomVideoSDKLiveTranscriptionHelper* trans = video_sdk_obj->getLiveTranscriptionHelper();

// Check permissions
bool canStart = trans->canStartLiveTranscription();

if (canStart) {
    // Start transcription
    trans->startLiveTranscription();
}

// Stop transcription
trans->stopLiveTranscription();

// Set language (first available entry; guard against an empty list)
IVideoSDKVector<ILiveTranscriptionLanguage*>* langs = trans->getAvailableSpokenLanguages();
if (langs && langs->GetCount() > 0) {
    trans->setSpokenLanguage(langs->GetItem(0)->getLTTLanguageID());
}
```

**Receive messages**: Implement `onLiveTranscriptionMsgInfoReceived()` in delegate.
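
The first available language is not necessarily the one you want. This sketch prefers a configured language and falls back to the first entry, comparing the language ID as a string such as `"en"`; `chooseLanguage` and the `FakeLanguage` stand-in are hypothetical.

```cpp
#include <string>
#include <vector>

// Hypothetical stand-in. The language ID is a string such as "en".
struct FakeLanguage {
    std::string id;
    const char* getLTTLanguageID() const { return id.c_str(); }
};

// Hypothetical helper: returns the preferred language if offered, otherwise the
// first non-null entry, or nullptr when nothing is available.
const FakeLanguage* chooseLanguage(const std::vector<const FakeLanguage*>& available,
                                   const std::string& preferredId) {
    const FakeLanguage* fallback = nullptr;
    for (const FakeLanguage* lang : available) {
        if (lang == nullptr) continue;
        if (preferredId == lang->getLTTLanguageID()) return lang;
        if (fallback == nullptr) fallback = lang;
    }
    return fallback;
}
```

Call `setSpokenLanguage()` only when the result is non-null.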

### Command Channel

**Purpose**: Custom command messaging between participants.

```cpp
IZoomVideoSDKCmdChannel* cmd = video_sdk_obj->getCmdChannel();

// Send command to user
cmd->sendCommand(user, "custom-command-data");
```

**Receive**: Implement `onCommandReceived()` in delegate.
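
The channel carries a plain string, so sender and receiver need to agree on its layout. A minimal sketch, assuming a hypothetical `type|payload` convention; `Command`, `encodeCommand`, and `decodeCommand` are illustrative names, not SDK functions.

```cpp
#include <string>

// Hypothetical message layout: "<type>|<payload>".
struct Command {
    std::string type;  // assumption: non-empty and free of '|'
    std::string payload;
};

// Builds the string handed to sendCommand().
std::string encodeCommand(const Command& command) {
    return command.type + "|" + command.payload;
}

// Parses the string from onCommandReceived(); returns false on malformed input.
bool decodeCommand(const std::string& raw, Command& out) {
    // Split on the first '|' only, so the payload may itself contain '|'.
    const std::string::size_type separator = raw.find('|');
    if (separator == std::string::npos || separator == 0) return false;
    out.type = raw.substr(0, separator);
    out.payload = raw.substr(separator + 1);
    return true;
}
```

Sending would then look like `cmd->sendCommand(user, encodeCommand({"react", "clap"}).c_str())`.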

### Phone Helper

**Purpose**: PSTN dial-out.

```cpp
IZoomVideoSDKPhoneHelper* phone = video_sdk_obj->getPhoneHelper();

// Get supported countries
IVideoSDKVector<IZoomVideoSDKPhoneSupportCountryInfo*>* countries = phone->getSupportCountryInfo();

// Invite by phone
phone->inviteByPhone(countryCode, phoneNumber, displayName);

// Cancel invitation
phone->cancelInviteByPhone(success_callback, fail_callback);
```

### Settings Helpers

**Purpose**: Configure audio/video/share settings.

```cpp
// Audio settings
IZoomVideoSDKAudioSettingHelper* audioSettings = video_sdk_obj->getAudioSettingHelper();
audioSettings->setMicVolume(volume);
audioSettings->setSpeakerVolume(volume);

// Video settings
IZoomVideoSDKVideoSettingHelper* videoSettings = video_sdk_obj->getVideoSettingHelper();
videoSettings->setOriginalSizeMode(true);

// Share settings
IZoomVideoSDKShareSettingHelper* shareSettings = video_sdk_obj->getShareSettingHelper();
```

---

## Level 3: Users

**Purpose**: Access individual user objects.

```cpp
// Get current user
IZoomVideoSDKUser* myself = video_sdk_obj->getSessionInfo()->getMyself();

// Get all users
IVideoSDKVector<IZoomVideoSDKUser*>* users = video_sdk_obj->getSessionInfo()->getAllUsers();

// Iterate users
for (int i = 0; i < users->GetCount(); i++) {
    IZoomVideoSDKUser* user = users->GetItem(i);
    
    const char* name = user->getUserName();
    bool isHost = user->isHost();
    bool isManager = user->isManager();
}
```

**User Methods**:
```cpp
// User info
const char* getUserName();
const char* getUserGuid();
bool isHost();
bool isManager();

// Raw video pipe
IZoomVideoSDKRawDataPipe* GetVideoPipe();  // Level 4

// Audio status  
IZoomVideoSDKAudioStatus* getAudioStatus();

// Raw share pipe
IZoomVideoSDKRawDataPipe* GetSharePipe();  // Level 4
```
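
These accessors are enough to locate a specific participant before descending to Level 4. A minimal sketch, assuming the users have been copied into a `std::vector`; `findHost`, `findByName`, and the `FakeUser` stand-in are hypothetical.

```cpp
#include <string>
#include <vector>

// Hypothetical stand-in exposing two of the user accessors.
struct FakeUser {
    std::string name;
    bool host;
    const char* getUserName() const { return name.c_str(); }
    bool isHost() const { return host; }
};

// Returns the first user flagged as host, or nullptr if there is none.
FakeUser* findHost(const std::vector<FakeUser*>& users) {
    for (FakeUser* user : users) {
        if (user != nullptr && user->isHost()) return user;
    }
    return nullptr;
}

// Returns the first user whose name matches exactly, or nullptr.
FakeUser* findByName(const std::vector<FakeUser*>& users, const std::string& name) {
    for (FakeUser* user : users) {
        if (user == nullptr) continue;
        const char* current = user->getUserName();
        if (current != nullptr && name == current) return user;  // compares content
    }
    return nullptr;
}
```

Display names may not be unique, so prefer an identifier over the name when two participants could collide.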

---

## Level 4: User Pipes

**Purpose**: Subscribe to raw video/share data from specific users.

### Video Pipe

```cpp
IZoomVideoSDKUser* user = /* get from session */;
IZoomVideoSDKRawDataPipe* videoPipe = user->GetVideoPipe();

// Subscribe to user's video
class VideoDelegate : public IZoomVideoSDKRawDataPipeDelegate {
    void onRawDataFrameReceived(YUVRawDataI420* data) override {
        // Process YUV420 frame
    }
    
    void onRawDataStatusChanged(RawDataStatus status) override {
        // Video on/off
    }
};

videoPipe->subscribe(ZoomVideoSDKResolution_720P, new VideoDelegate());

// Unsubscribe
videoPipe->unSubscribe();
```
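
To copy or save a frame you need the plane sizes. I420 stores one full-resolution Y plane followed by U and V planes subsampled by two in each direction. A minimal sketch, assuming tightly packed planes (no row padding); `I420Layout` and `i420Layout` are hypothetical names.

```cpp
#include <cstddef>

// Hypothetical helper type. Assumption: planes are tightly packed (stride == width).
struct I420Layout {
    std::size_t ySize;  // one byte per pixel
    std::size_t uSize;  // one byte per 2x2 pixel block
    std::size_t vSize;  // same size as U
    std::size_t total() const { return ySize + uSize + vSize; }
};

I420Layout i420Layout(std::size_t width, std::size_t height) {
    // Round up so odd dimensions still cover the last row and column.
    const std::size_t chroma = ((width + 1) / 2) * ((height + 1) / 2);
    return I420Layout{width * height, chroma, chroma};
}
```

For a 1280x720 frame this gives 921,600 bytes of Y plus 230,400 bytes each of U and V, or 1,382,400 bytes in total. Read the width and height from each frame rather than assuming the resolution you requested.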

### Share Pipe

```cpp
IZoomVideoSDKUser* user = /* get from session */;
IZoomVideoSDKRawDataPipe* sharePipe = user->GetSharePipe();

// Subscribe to user's share (same pattern as video)
sharePipe->subscribe(ZoomVideoSDKResolution_1080P, new ShareDelegate());
```
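
Video and share pipes have the same interface, so one wrapper can tie a delegate's lifetime to its subscription for both. A minimal sketch, assuming the application owns the delegate; `PipeSubscription` and the `Fake*` stand-ins (which omit the resolution argument) are hypothetical.

```cpp
#include <memory>
#include <utility>

// Hypothetical stand-ins; the resolution argument is omitted for brevity.
struct FakeDelegate {
    virtual ~FakeDelegate() = default;
};

struct FakePipe {
    FakeDelegate* listener = nullptr;
    bool subscribe(FakeDelegate* delegate) { listener = delegate; return true; }
    void unSubscribe() { listener = nullptr; }
};

// Hypothetical wrapper. Assumption: the application owns the delegate.
class PipeSubscription {
public:
    PipeSubscription(FakePipe* pipe, std::unique_ptr<FakeDelegate> delegate)
        : pipe_(pipe), delegate_(std::move(delegate)) {
        active_ = pipe_ != nullptr && delegate_ && pipe_->subscribe(delegate_.get());
    }

    // The destructor body runs before members are destroyed, so the pipe is
    // unsubscribed before the delegate is freed.
    ~PipeSubscription() {
        if (active_) pipe_->unSubscribe();
    }

    PipeSubscription(const PipeSubscription&) = delete;
    PipeSubscription& operator=(const PipeSubscription&) = delete;

    bool active() const { return active_; }

private:
    FakePipe* pipe_;
    std::unique_ptr<FakeDelegate> delegate_;
    bool active_ = false;
};
```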

---

## Navigation Patterns

### Pattern: Feature → Helper

**"I want to do X"** → Find the helper that controls X.

| Want to... | Navigate to... |
|-----------|---------------|
| Start my audio | `getAudioHelper()->startAudio()` |
| Start my video | `getVideoHelper()->startVideo()` |
| Share my screen | `getShareHelper()->startShare()` |
| Send chat | `getChatHelper()->sendChatToAll()` |
| Start recording | `getRecordingHelper()->startCloudRecording()` |
| Start live stream | `getLiveStreamHelper()->startLiveStream()` |
| Start transcription | `getLiveTranscriptionHelper()->startLiveTranscription()` |

### Pattern: Receive Data → Pipes

**"I want to receive X from others"** → Subscribe to user pipes or implement delegate callbacks.

| Want to receive... | Navigate to... |
|-------------------|---------------|
| Others' video (raw) | `user->GetVideoPipe()->subscribe()` |
| Others' share (raw) | `user->GetSharePipe()->subscribe()` |
| Mixed audio (raw) | `getAudioHelper()->subscribe()` + `onMixedAudioRawDataReceived()` |
| Per-user audio (raw) | `getAudioHelper()->subscribe()` + `onOneWayAudioRawDataReceived()` |
| Chat messages | Implement `onChatNewMessageNotify()` |
| Commands | Implement `onCommandReceived()` |

### Pattern: Virtual Devices → Session Context

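**"I want to inject custom data"** → Set virtual devices in the session context BEFORE joining. Custom share is the exception: it is started through the share helper, not the session context.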

| Want to inject... | Navigate to... |
|------------------|---------------|
| Custom audio (mic) | `session_context.virtualAudioMic = new MyMic()` |
| Custom video | `session_context.externalVideoSource = new MyVideo()` |
| Virtual speaker (headless) | `session_context.virtualAudioSpeaker = new MySpeaker()` |
| Custom share | `getShareHelper()->startSharingExternalSource(source)` |

---

## Quick Reference

### Get SDK Object
```cpp
IZoomVideoSDK* sdk = CreateZoomVideoSDKObj();
```

### Get Session
```cpp
IZoomVideoSDKSession* session = sdk->getSessionInfo();
```

### Get Users
```cpp
IZoomVideoSDKUser* myself = session->getMyself();
IVideoSDKVector<IZoomVideoSDKUser*>* all = session->getAllUsers();
IVideoSDKVector<IZoomVideoSDKUser*>* remote = session->getRemoteUsers();
```

### Get Helpers
```cpp
IZoomVideoSDKAudioHelper* audio = sdk->getAudioHelper();
IZoomVideoSDKVideoHelper* video = sdk->getVideoHelper();
IZoomVideoSDKShareHelper* share = sdk->getShareHelper();
IZoomVideoSDKChatHelper* chat = sdk->getChatHelper();
IZoomVideoSDKRecordingHelper* rec = sdk->getRecordingHelper();
IZoomVideoSDKLiveStreamHelper* stream = sdk->getLiveStreamHelper();
IZoomVideoSDKLiveTranscriptionHelper* trans = sdk->getLiveTranscriptionHelper();
IZoomVideoSDKCmdChannel* cmd = sdk->getCmdChannel();
```

### Get Pipes
```cpp
IZoomVideoSDKRawDataPipe* videoPipe = user->GetVideoPipe();
IZoomVideoSDKRawDataPipe* sharePipe = user->GetSharePipe();
```

---

## Complete Navigation Example

```cpp
// Level 1: SDK Singleton
IZoomVideoSDK* sdk = CreateZoomVideoSDKObj();
sdk->initialize(init_params);
sdk->joinSession(session_context);
// Joining completes asynchronously: run the remaining steps after onSessionJoin() fires

// Level 2A: Session Info
IZoomVideoSDKSession* session = sdk->getSessionInfo();

// Level 3: Users
IZoomVideoSDKUser* myself = session->getMyself();
IVideoSDKVector<IZoomVideoSDKUser*>* remote = session->getRemoteUsers();

// Level 4: Subscribe to the first remote user's video (if anyone else has joined)
if (remote && remote->GetCount() > 0) {
    IZoomVideoSDKUser* remoteUser = remote->GetItem(0);
    IZoomVideoSDKRawDataPipe* videoPipe = remoteUser->GetVideoPipe();
    videoPipe->subscribe(ZoomVideoSDKResolution_720P, videoDelegate);
}

// Level 2B: Control my audio
IZoomVideoSDKAudioHelper* audio = sdk->getAudioHelper();
audio->startAudio();
audio->subscribe();  // For raw audio callbacks

// Level 2B: Control my video
IZoomVideoSDKVideoHelper* video = sdk->getVideoHelper();
video->startVideo();

// Level 2B: Send chat
IZoomVideoSDKChatHelper* chat = sdk->getChatHelper();
chat->sendChatToAll("Hello!");

// Level 2B: Start recording
IZoomVideoSDKRecordingHelper* rec = sdk->getRecordingHelper();
if (rec->canStartRecording() == ZoomVideoSDKErrors_Success) {
    rec->startCloudRecording();
}
```
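
The example reads top to bottom, but the Level 2 to 4 steps only make sense once the join has completed. One way to express that is to queue them until the delegate's join callback runs. A minimal sketch, assuming you forward that callback yourself; `JoinGate` and its methods are hypothetical.

```cpp
#include <functional>
#include <mutex>
#include <utility>
#include <vector>

// Hypothetical helper: defers work until the session has been joined.
class JoinGate {
public:
    // Runs the action now if already joined, otherwise queues it.
    void whenJoined(std::function<void()> action) {
        {
            std::lock_guard<std::mutex> lock(mutex_);
            if (!joined_) {
                pending_.push_back(std::move(action));
                return;
            }
        }
        action();
    }

    // Assumption: called from your delegate's join callback.
    void markJoined() {
        std::vector<std::function<void()>> ready;
        {
            std::lock_guard<std::mutex> lock(mutex_);
            joined_ = true;
            ready.swap(pending_);
        }
        // Run outside the lock so actions may call whenJoined() themselves.
        for (auto& action : ready) action();
    }

private:
    std::mutex mutex_;
    bool joined_ = false;
    std::vector<std::function<void()>> pending_;
};
```

For example, `gate.whenJoined([sdk] { sdk->getAudioHelper()->startAudio(); });` can be written right after `joinSession()` and still runs only once the session is up.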

---

## See Also

- **[SDK Architecture Pattern](sdk-architecture-pattern.md)** - Universal 3-step pattern
- **[API Reference](../references/linux-reference.md)** - Complete API documentation
- **[Session Join Pattern](../examples/session-join-pattern.md)** - Working session join code
