# Chat (Linux)

Use chat when you need:

- bot commands
- status updates
- a control channel for media pipelines

This pattern fits when chat carries short control or status messages alongside your media workflow, rather than the media itself.
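
A minimal sketch of the routing logic, independent of any SDK: incoming chat text is parsed as a bot command, applied to a media pipeline, and answered with a status update. All names here (`ChatControlChannel`, `Pipeline`, `on_message`, `send`), the `/` prefix, the command names, and the sender allowlist are hypothetical and are not part of the Zoom Video SDK API. It assumes your integration calls `on_message` when a chat message arrives and supplies a `send` function that posts a chat message.

```python
from typing import Callable, Dict, List, Set


class Pipeline:
    """Hypothetical stand-in for a media pipeline that can be started and stopped."""

    def __init__(self) -> None:
        self.running = False


class ChatControlChannel:
    """Hypothetical router from chat text to pipeline commands (not an SDK class)."""

    PREFIX = "/"  # Assumed convention: commands start with "/".

    def __init__(self, pipeline: Pipeline, send: Callable[[str], None],
                 allowed_senders: Set[str]) -> None:
        self._pipeline = pipeline
        self._send = send  # Assumed: wraps your SDK's chat-send call.
        self._allowed = allowed_senders
        # Each handler returns the status text to post back to chat.
        self._handlers: Dict[str, Callable[[], str]] = {
            "start": self._start,
            "stop": self._stop,
            "status": self._status,
        }

    def on_message(self, sender: str, text: str) -> bool:
        """Return True if the message was treated as a command and answered."""
        text = text.strip()
        if not text.startswith(self.PREFIX) or sender not in self._allowed:
            return False  # Ordinary chat or an unauthorized sender: ignore.
        words = text[len(self.PREFIX):].split()
        if not words:
            return False  # A bare prefix with no command name.
        name = words[0].lower()
        handler = self._handlers.get(name)
        self._send(handler() if handler else f"unknown command: {name}")
        return True

    def _start(self) -> str:
        self._pipeline.running = True
        return "pipeline started"

    def _stop(self) -> str:
        self._pipeline.running = False
        return "pipeline stopped"

    def _status(self) -> str:
        return "pipeline: " + ("running" if self._pipeline.running else "idle")


# Usage: collect outgoing messages in a list instead of sending them.
sent: List[str] = []
pipeline = Pipeline()
channel = ChatControlChannel(pipeline, sent.append, allowed_senders={"host"})
channel.on_message("host", "/start")
channel.on_message("guest", "/stop")  # Ignored: "guest" is not on the allowlist.
channel.on_message("host", "/status")
print(sent)  # ['pipeline started', 'pipeline: running']
```

The allowlist keeps arbitrary participants from controlling the pipeline. Replies never start with the command prefix, so the bot cannot trigger itself if its own messages are delivered back to it.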
