# Cloud Recording (Video SDK vs Meetings)

Clarify this distinction with customers:

- Meeting cloud recordings are managed via Meeting product settings and REST APIs.
- Video SDK sessions have a different lifecycle from Meetings; some "recording" requests actually mean "I want media output".
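
The two points above can be sketched as a small triage step: first establish the product, then, for Video SDK, establish whether the customer wants media output. This is a minimal sketch, assuming those two questions are enough to pick a direction. All names here (`Product`, `Route`, `route_recording_request`, `wants_media_output`) are hypothetical and are not Zoom SDK or REST API identifiers.

```python
from enum import Enum
from typing import Optional


class Product(Enum):
    # Hypothetical labels for the two products this note contrasts.
    MEETING = "meeting"
    VIDEO_SDK = "video_sdk"


class Route(Enum):
    # Hypothetical outcomes; these are not Zoom API values.
    ASK_PRODUCT = "ask whether this is a Meeting or a Video SDK session"
    ASK_INTENT = "ask whether they want a recording or media output"
    MEETING_CLOUD_RECORDING = "Meeting settings and REST APIs"
    VIDEO_SDK_MEDIA_OUTPUT = "Video SDK media output or export"
    VIDEO_SDK_RECORDING = "Video SDK session recording"


def route_recording_request(
    product: Optional[Product],
    wants_media_output: Optional[bool] = None,
) -> Route:
    """Pick the next step for a "recording" request; None means unanswered."""
    if product is None:
        return Route.ASK_PRODUCT
    if product is Product.MEETING:
        # Assumption: Meeting requests go straight to cloud recording guidance.
        return Route.MEETING_CLOUD_RECORDING
    # Video SDK: "recording" is ambiguous, so confirm the intent first.
    if wants_media_output is None:
        return Route.ASK_INTENT
    if wants_media_output:
        return Route.VIDEO_SDK_MEDIA_OUTPUT
    return Route.VIDEO_SDK_RECORDING
```

Unanswered questions return an `ASK_*` route instead of a default, so a Video SDK request is never silently handled as a Meeting cloud recording.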

Use this note when someone asks for "recording" but the real requirement is media output or export behavior in a Video SDK session.
