# Command Channel

Complete working code for custom command messaging between participants on Linux.

**Official Sample**: [videosdk-linux-raw-recording-sample](https://github.com/zoom/videosdk-linux-raw-recording-sample)

---

## Overview

The command channel enables custom data exchange between participants within the same session. Use cases:
- Application-specific signaling
- Session transfer / waiting room coordination
- Real-time collaboration data
- Custom control messages

```
+-------------------------------------------------------------------+
|                    COMMAND CHANNEL FLOW (Linux)                   |
+-------------------------------------------------------------------+
|  Sender:                                                          |
|    getCmdChannel() -> sendCommand(nullptr, msg) [broadcast]       |
|    getCmdChannel() -> sendCommand(user, msg)    [targeted]        |
|                                                                   |
|  Receiver:                                                        |
|    onCommandReceived(sender, command) callback                    |
|                                                                   |
|  IMPORTANT: Command channel is SESSION-SCOPED.                    |
|  It does NOT span across different sessions.                      |
+-------------------------------------------------------------------+
```

**Key difference from Windows**: On Linux, strings are `const char*` (UTF-8), not `const wchar_t*` (wide strings). See [Windows Command Channel](../../windows/examples/command-channel.md) for comparison.
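
One consequence of UTF-8 is that `std::string::size()` reports bytes, not characters, so non-ASCII text takes more space than its visible length suggests. A minimal sketch of the difference, assuming valid UTF-8 input (`CountCodePoints` is a hypothetical helper, not an SDK function):

```cpp
#include <cstddef>
#include <string>

// Hypothetical helper: counts UTF-8 code points. Assumes valid UTF-8.
std::size_t CountCodePoints(const std::string& utf8) {
    std::size_t count = 0;
    for (unsigned char c : utf8) {
        // Continuation bytes have the form 10xxxxxx and do not start a code point
        if ((c & 0xC0) != 0x80) {
            ++count;
        }
    }
    return count;
}
```

For example, `"café"` is 4 code points but 5 bytes, because `é` is encoded in two bytes.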

---

## Limitations

| Limit | Value |
|-------|-------|
| Max message rate | 60 messages/second |
| Max message size | ~1 KB (recommended) |
| Reliability | Best effort (delivery not guaranteed) |
| Scope | Same session only |
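
The rate and size limits can be checked on the client before each send. A minimal sketch using a sliding one-second window, assuming the recommended size means 1024 bytes (`CommandLimiter` is hypothetical, not part of the SDK):

```cpp
#include <chrono>
#include <cstddef>
#include <deque>
#include <string>

// Hypothetical client-side guard. Not thread-safe: call it from the GLib main thread.
class CommandLimiter {
public:
    using Clock = std::chrono::steady_clock;

    // Returns true and records the send if the command fits both limits
    bool TryAcquire(const std::string& command, Clock::time_point now = Clock::now()) {
        if (command.size() > kMaxBytes) {
            return false;
        }
        // Drop timestamps that are at least one second old
        while (!m_sent.empty() && now - m_sent.front() >= std::chrono::seconds(1)) {
            m_sent.pop_front();
        }
        if (m_sent.size() >= kMaxPerSecond) {
            return false;
        }
        m_sent.push_back(now);
        return true;
    }

private:
    static constexpr std::size_t kMaxPerSecond = 60;
    static constexpr std::size_t kMaxBytes = 1024;  // Assumption: ~1 KB read as 1024 bytes
    std::deque<Clock::time_point> m_sent;
};
```

Call `TryAcquire(msg)` before `sendCommand()`, and queue or drop the message when it returns `false`.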

**Note**: Commands are not persisted, so late joiners do not receive commands sent before they joined.
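
If late joiners need the current application state, one option is for the sender to remember the latest command per topic and replay those commands to each new participant. A minimal sketch, assuming only the most recent value per key matters (`StateSnapshot` and the key names are hypothetical):

```cpp
#include <map>
#include <string>
#include <vector>

// Hypothetical store: keeps only the most recent command for each key
class StateSnapshot {
public:
    void Record(const std::string& key, const std::string& command) {
        m_latest[key] = command;  // Overwrites any older command for this key
    }

    // Commands to resend to a late joiner, ordered by key
    std::vector<std::string> Replay() const {
        std::vector<std::string> commands;
        for (const auto& entry : m_latest) {
            commands.push_back(entry.second);
        }
        return commands;
    }

    // State is session-scoped, so discard it when leaving the session
    void Clear() { m_latest.clear(); }

private:
    std::map<std::string, std::string> m_latest;
};
```

Record each state-changing command as you broadcast it, then send the `Replay()` results with a targeted `sendCommand(user, msg)` when a participant joins.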

---

## Threading Requirement

ALL SDK calls, including `getCmdChannel()` and `sendCommand()`, must be made from the GLib main thread (the thread running the GLib main loop). Calling SDK methods from a `std::thread` or any other background thread returns `ZoomVideoSDKErrors_Internal_Error` (error code 2).

Use `g_idle_add()` to schedule SDK calls from background threads. See [Common Issues](../troubleshooting/common-issues.md) for details.
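
Conceptually, `g_idle_add()` hands work to the main loop instead of running it on the calling thread. The sketch below models that handoff with the standard library only; `MainThreadQueue` is a hypothetical stand-in for illustration, not GLib's implementation:

```cpp
#include <cstddef>
#include <functional>
#include <mutex>
#include <utility>
#include <vector>

// Hypothetical model of "post from any thread, run on the main thread"
class MainThreadQueue {
public:
    // Safe from any thread: only stores the task (the role g_idle_add() plays)
    void Post(std::function<void()> task) {
        std::lock_guard<std::mutex> lock(m_mutex);
        m_tasks.push_back(std::move(task));
    }

    // Main thread only: runs each queued task once and returns how many ran
    std::size_t Drain() {
        std::vector<std::function<void()>> batch;
        {
            std::lock_guard<std::mutex> lock(m_mutex);
            batch.swap(m_tasks);
        }
        // Run outside the lock so a task can call Post() without deadlocking
        for (auto& task : batch) {
            task();
        }
        return batch.size();
    }

private:
    std::mutex m_mutex;
    std::vector<std::function<void()>> m_tasks;
};
```

Because the task runs later, anything it uses must be copied or must outlive the call that posted it.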

---

## Complete Working Code

### CommandHandler.h

```cpp
#ifndef COMMAND_HANDLER_H
#define COMMAND_HANDLER_H

#include "zoom_video_sdk_api.h"
#include "zoom_video_sdk_interface.h"
#include <glib.h>
#include <string>
#include <functional>

USING_ZOOM_VIDEO_SDK_NAMESPACE

class CommandHandler {
public:
    CommandHandler(IZoomVideoSDK* sdk);

    // Send commands (MUST be called from GLib main thread)
    bool SendToAll(const std::string& command);
    bool SendToUser(IZoomVideoSDKUser* user, const std::string& command);

    // Schedule send from a background thread (thread-safe)
    void SendToAllFromBackground(const std::string& command);

    // Connection status
    bool IsConnected() const { return m_connected; }

    // Callbacks from delegate
    void OnCommandReceived(IZoomVideoSDKUser* sender, const char* command);
    void OnConnectResult(bool success);

    // Set message handler
    using MessageCallback = std::function<void(IZoomVideoSDKUser*, const std::string&)>;
    void SetMessageHandler(MessageCallback callback) { m_callback = callback; }

private:
    IZoomVideoSDK* m_sdk;
    IZoomVideoSDKCmdChannel* m_cmdChannel;
    bool m_connected;
    MessageCallback m_callback;
};

#endif // COMMAND_HANDLER_H
```

### CommandHandler.cpp

```cpp
#include "CommandHandler.h"
#include <cstdio>

// Context struct for g_idle_add() — used to schedule SDK calls from background threads
struct SendCmdContext {
    IZoomVideoSDK* sdk;
    std::string cmd;
};

// Runs on the GLib main thread — safe to call SDK methods here
static gboolean sendCommandOnMainThread(gpointer data) {
    auto* ctx = static_cast<SendCmdContext*>(data);
    IZoomVideoSDKCmdChannel* ch = ctx->sdk->getCmdChannel();
    if (ch) {
        ZoomVideoSDKErrors err = ch->sendCommand(nullptr, ctx->cmd.c_str());
        if (err != ZoomVideoSDKErrors_Success) {
            printf("[CMD] Send failed: %d\n", err);
        }
    }
    delete ctx;
    return G_SOURCE_REMOVE;  // One-shot — do not repeat
}

CommandHandler::CommandHandler(IZoomVideoSDK* sdk)
    : m_sdk(sdk)
    , m_cmdChannel(nullptr)
    , m_connected(false) {
}

bool CommandHandler::SendToAll(const std::string& command) {
    if (!m_cmdChannel) {
        m_cmdChannel = m_sdk->getCmdChannel();
    }

    if (!m_cmdChannel) {
        printf("[CMD] Command channel not available\n");
        return false;
    }

    ZoomVideoSDKErrors err = m_cmdChannel->sendCommand(nullptr, command.c_str());
    if (err == ZoomVideoSDKErrors_Success) {
        printf("[CMD] Sent to all: %s\n", command.c_str());
        return true;
    }

    printf("[CMD] Send failed: %d\n", err);
    return false;
}

bool CommandHandler::SendToUser(IZoomVideoSDKUser* user, const std::string& command) {
    if (!user) return false;

    if (!m_cmdChannel) {
        m_cmdChannel = m_sdk->getCmdChannel();
    }

    if (!m_cmdChannel) {
        return false;
    }

    ZoomVideoSDKErrors err = m_cmdChannel->sendCommand(user, command.c_str());
    if (err == ZoomVideoSDKErrors_Success) {
        printf("[CMD] Sent to %s: %s\n", user->getUserName(), command.c_str());
        return true;
    }

    printf("[CMD] Send failed: %d\n", err);
    return false;
}

void CommandHandler::SendToAllFromBackground(const std::string& command) {
    // Thread-safe: g_idle_add queues work onto the GLib main loop
    auto* ctx = new SendCmdContext{m_sdk, command};
    g_idle_add(sendCommandOnMainThread, ctx);
}

void CommandHandler::OnCommandReceived(IZoomVideoSDKUser* sender, const char* command) {
    if (!sender || !command) return;

    std::string cmdStr(command);
    printf("[CMD] From %s: %s\n", sender->getUserName(), cmdStr.c_str());

    if (m_callback) {
        m_callback(sender, cmdStr);
    }
}

void CommandHandler::OnConnectResult(bool success) {
    m_connected = success;
    printf("[CMD] Command channel %s\n", success ? "connected" : "failed");
}
```

### Using in Delegate

```cpp
class BotDelegate : public IZoomVideoSDKDelegate {
private:
    CommandHandler* m_cmdHandler;

public:
    BotDelegate(IZoomVideoSDK* sdk) {
        m_cmdHandler = new CommandHandler(sdk);

        m_cmdHandler->SetMessageHandler([this](IZoomVideoSDKUser* sender,
                                                const std::string& cmd) {
            HandleCommand(sender, cmd);
        });
    }

    void onCommandChannelConnectResult(bool isSuccess) override {
        m_cmdHandler->OnConnectResult(isSuccess);
        if (isSuccess) {
            // Channel ready — safe to send commands now
            m_cmdHandler->SendToAll("{\"type\":\"hello\"}");
        }
    }

    void onCommandReceived(IZoomVideoSDKUser* sender, const zchar_t* strCmd) override {
        m_cmdHandler->OnCommandReceived(sender, strCmd);
    }

    // ... other delegate methods ...

private:
    void HandleCommand(IZoomVideoSDKUser* sender, const std::string& cmd) {
        // Substring match on compact JSON (not a full parse); reply to "ping" with "pong"
        if (cmd.find("\"type\":\"ping\"") != std::string::npos) {
            m_cmdHandler->SendToUser(sender, "{\"type\":\"pong\"}");
        }
    }
};
```
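
The substring match in `HandleCommand` misses messages that contain whitespace, such as `{"type": "ping"}`. A slightly more tolerant sketch, assuming flat JSON objects whose `type` value has no escaped quotes (`ExtractType` is hypothetical; a real JSON library is the safer choice for anything richer):

```cpp
#include <cstddef>
#include <string>

// Hypothetical helper: returns the string value after the first "type" key, or "" if absent.
// Assumes a flat object with no escaped quotes in the value. Not a JSON parser.
std::string ExtractType(const std::string& json) {
    const std::string key = "\"type\"";
    const char* whitespace = " \t\r\n";

    std::size_t pos = json.find(key);
    if (pos == std::string::npos) return "";

    // Expect ':' after optional whitespace
    pos = json.find_first_not_of(whitespace, pos + key.size());
    if (pos == std::string::npos || json[pos] != ':') return "";

    // Expect the opening quote after optional whitespace
    pos = json.find_first_not_of(whitespace, pos + 1);
    if (pos == std::string::npos || json[pos] != '"') return "";

    const std::size_t end = json.find('"', pos + 1);
    if (end == std::string::npos) return "";
    return json.substr(pos + 1, end - pos - 1);
}
```

With this helper, the check in `HandleCommand` becomes `if (ExtractType(cmd) == "ping")`.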

---

## Sending from a Background Thread

To send a command from a polling thread, HTTP handler, or any other non-main thread, use `SendToAllFromBackground()`, which calls `g_idle_add()` internally:

```cpp
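#include "CommandHandler.h"
#include <atomic>
#include <chrono>
#include <thread>

std::atomic<bool> running{true};    // Set to false to stop the loop
std::string fetchDataFromServer();  // Placeholder: implemented by your application

// From a background polling thread:
void pollingThread(CommandHandler* cmdHandler) {
    while (running) {
        std::string data = fetchDataFromServer();
        if (!data.empty()) {
            // Thread-safe: schedules the send on the GLib main thread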
            cmdHandler->SendToAllFromBackground(data);
        }
        std::this_thread::sleep_for(std::chrono::seconds(3));
    }
}
```

**Do NOT call `sendCommand()` directly from background threads** — it returns error code 2 (`Internal_Error`).
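
Data fetched from a server can exceed the recommended message size. One approach is to split it before queuing, cutting only at UTF-8 character boundaries so each piece stays a valid string. A minimal sketch, assuming valid UTF-8 input (`SplitUtf8` is hypothetical):

```cpp
#include <algorithm>
#include <cstddef>
#include <stdexcept>
#include <string>
#include <vector>

// Hypothetical helper: splits valid UTF-8 into pieces of at most maxBytes bytes
std::vector<std::string> SplitUtf8(const std::string& data, std::size_t maxBytes) {
    if (maxBytes < 4) {
        // A single UTF-8 character can take up to 4 bytes
        throw std::invalid_argument("maxBytes must be at least 4");
    }

    std::vector<std::string> chunks;
    std::size_t start = 0;
    while (start < data.size()) {
        std::size_t end = std::min(start + maxBytes, data.size());
        // Back up while the cut would land on a continuation byte (10xxxxxx)
        while (end < data.size() && end > start + 1 &&
               (static_cast<unsigned char>(data[end]) & 0xC0) == 0x80) {
            --end;
        }
        chunks.push_back(data.substr(start, end - start));
        start = end;
    }
    return chunks;
}
```

Since delivery is best effort, the receiver needs a way to detect missing pieces, for example an index and total count in each message. Leave room for that header when choosing `maxBytes`.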

---

## Command Channel Lifecycle

1. Call `joinSession()` — the command channel connects automatically
2. `onCommandChannelConnectResult(true)` fires when ready
3. Send commands with `sendCommand(nullptr, msg)` (broadcast) or `sendCommand(user, msg)` (targeted)
4. Receive commands via `onCommandReceived(sender, command)` callback
5. Channel disconnects when you leave the session

**Session-scoped**: The command channel only works between participants in the same session. It does NOT span across different sessions.
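
The lifecycle steps above can be sketched as a small state machine. This is an application-side model, not an SDK type: `ChannelLifecycle` and its method names are hypothetical, and it assumes you call them from your own join, connect-result, and leave handling.

```cpp
enum class ChannelState { Disconnected, Connecting, Connected };

// Hypothetical tracker for the command channel lifecycle
class ChannelLifecycle {
public:
    // Step 1: joinSession() was called and the channel is connecting
    void OnJoinRequested() { m_state = ChannelState::Connecting; }

    // Step 2: forward the onCommandChannelConnectResult() value
    void OnConnectResult(bool success) {
        m_state = success ? ChannelState::Connected : ChannelState::Disconnected;
    }

    // Step 5: the session ended, so the channel is gone
    void OnSessionLeft() { m_state = ChannelState::Disconnected; }

    // Step 3 is only valid while connected
    bool CanSend() const { return m_state == ChannelState::Connected; }

    ChannelState State() const { return m_state; }

private:
    ChannelState m_state = ChannelState::Disconnected;
};
```

Resetting on leave matters when a bot joins several sessions in sequence: a flag that is only set from the connect result would still read as connected while the next session is joining.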

---

## Common Issues

### Commands Not Received

**Cause**: Channel not connected yet

**Fix**: Wait for `onCommandChannelConnectResult(true)` before sending:
```cpp
void onCommandChannelConnectResult(bool isSuccess) override {
    if (isSuccess) {
        // NOW safe to send commands
    }
}
```
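
If commands can be produced before the channel is ready, one option is to buffer them and flush on connect. A minimal sketch, assuming all calls happen on the GLib main thread (`PendingSender` is hypothetical, and the injected function stands in for a call such as `SendToAll`):

```cpp
#include <functional>
#include <string>
#include <utility>
#include <vector>

// Hypothetical wrapper: holds commands until the channel reports it is connected
class PendingSender {
public:
    using SendFn = std::function<void(const std::string&)>;

    explicit PendingSender(SendFn send) : m_send(std::move(send)) {}

    void Send(const std::string& command) {
        if (m_connected) {
            m_send(command);
        } else {
            m_pending.push_back(command);
        }
    }

    // Forward the onCommandChannelConnectResult() value here
    void OnConnectResult(bool success) {
        m_connected = success;
        if (!success) return;  // Keep buffered commands for a later connect

        std::vector<std::string> batch;
        batch.swap(m_pending);
        for (const auto& command : batch) {
            m_send(command);  // Flushed in the order they were queued
        }
    }

private:
    SendFn m_send;
    bool m_connected = false;
    std::vector<std::string> m_pending;
};
```

Keep the buffer small: flushing more than 60 commands at once would exceed the message rate limit.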

### Error 2 (Internal_Error) on sendCommand

**Cause**: Calling the SDK from a background thread

**Fix**: Use `g_idle_add()` to schedule the call on the GLib main thread (see `SendToAllFromBackground()` above).
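
To find the offending call site, it can help to record the main thread's ID at startup and compare against it before SDK calls. A minimal sketch, assuming the guard is constructed on the thread that runs the GLib main loop (`MainThreadGuard` is hypothetical):

```cpp
#include <thread>

// Hypothetical diagnostic helper. Construct it on the GLib main thread.
class MainThreadGuard {
public:
    MainThreadGuard() : m_mainId(std::this_thread::get_id()) {}

    // The default argument is evaluated at the call site, so it is the caller's thread ID
    bool IsMainThread(std::thread::id caller = std::this_thread::get_id()) const {
        return caller == m_mainId;
    }

private:
    std::thread::id m_mainId;
};
```

Log or assert on `IsMainThread()` at the top of any function that calls the SDK.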

### Targeted Send Fails

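**Cause**: The user pointer may be stale if that user has disconnected

**Fix**: Use broadcast (`sendCommand(nullptr, msg)`), which does not depend on a user pointer. Every participant in the session receives a broadcast, so receivers must ignore messages not meant for them: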
```cpp
// More reliable — broadcast to all
cmdChannel->sendCommand(nullptr, msg.c_str());

// Risky — user pointer may be stale
cmdChannel->sendCommand(userPtr, msg.c_str());
```
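
To keep per-user delivery while broadcasting, the sender can prefix each message with a recipient ID that receivers filter on. A minimal sketch; the `id|payload` format and both function names are hypothetical, and it assumes IDs never contain `|`:

```cpp
#include <cstddef>
#include <string>

// Hypothetical wire format: "<recipientId>|<payload>". Assumes IDs contain no '|'.
std::string AddressTo(const std::string& recipientId, const std::string& payload) {
    return recipientId + '|' + payload;
}

// Returns true and fills payload only when the message is addressed to myId
bool TryReadAddressed(const std::string& message, const std::string& myId,
                      std::string& payload) {
    const std::size_t sep = message.find('|');
    if (sep == std::string::npos || message.compare(0, sep, myId) != 0) {
        return false;
    }
    payload = message.substr(sep + 1);
    return true;
}
```

This filter is a convention, not access control: every participant still receives the full message, so avoid broadcasting private data this way.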

---

## Related Documentation

- [Session Join Pattern](session-join-pattern.md) - Session setup with GLib main loop
- [Common Issues](../troubleshooting/common-issues.md) - Threading and GLib requirements
- [Windows Command Channel](../../windows/examples/command-channel.md) - Windows equivalent (uses `wchar_t`)
- [Web Command Channel](../../web/examples/command-channel.md) - Web SDK equivalent
- [Authorization](../../references/authorization.md) - JWT `roleType` for host/co-host
