# Live Streaming (Linux)

Typical pattern:

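- capture raw audio and video from the session
- encode the raw media, then mux it into the format the destination expects
- push the resulting stream to an RTMP or WebRTC destination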
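
The steps above can be sketched with FFmpeg handling the encode, mux, and push stages. This is a minimal sketch, assuming the capture process writes tightly packed I420 video and 16-bit little-endian PCM audio into two named pipes, and that `ffmpeg` is installed with `libx264`. FFmpeg, the pipe layout, the default values, and the names `StreamConfig`, `i420_frame_bytes`, `build_ffmpeg_args`, and `start_relay` are illustrative assumptions, not part of the SDK.

```python
import os
import subprocess
from dataclasses import dataclass


@dataclass(frozen=True)
class StreamConfig:
    """Hypothetical settings; they must match what the capture step produces."""
    width: int = 1280         # assumption
    height: int = 720         # assumption
    fps: int = 30             # assumption
    sample_rate: int = 32000  # assumption: PCM input rate in Hz
    channels: int = 1         # assumption: mono input


def i420_frame_bytes(width: int, height: int) -> int:
    """Size of one packed I420 frame: full Y plane plus subsampled U and V."""
    chroma = ((width + 1) // 2) * ((height + 1) // 2)
    return width * height + 2 * chroma


def build_ffmpeg_args(cfg: StreamConfig, video_fifo: str,
                      audio_fifo: str, rtmp_url: str) -> list:
    """Hypothetical helper: raw pipes in, H.264/AAC in FLV out."""
    return [
        "ffmpeg",
        # Raw video has no header, so format, size, and rate must be declared.
        "-f", "rawvideo", "-pixel_format", "yuv420p",
        "-video_size", f"{cfg.width}x{cfg.height}",
        "-framerate", str(cfg.fps), "-i", video_fifo,
        # Raw PCM also has no header.
        "-f", "s16le", "-ar", str(cfg.sample_rate),
        "-ac", str(cfg.channels), "-i", audio_fifo,
        # Encode video; at most two seconds between keyframes (assumption).
        "-c:v", "libx264", "-preset", "veryfast", "-tune", "zerolatency",
        "-b:v", "2500k", "-g", str(cfg.fps * 2),
        # Encode audio, resampled to 44.1 kHz (assumption).
        "-c:a", "aac", "-b:a", "128k", "-ar", "44100",
        # Mux into FLV and push over RTMP.
        "-f", "flv", rtmp_url,
    ]


def start_relay(cfg: StreamConfig, video_fifo: str,
                audio_fifo: str, rtmp_url: str) -> subprocess.Popen:
    """Create the named pipes if missing and launch FFmpeg."""
    for path in (video_fifo, audio_fifo):
        if not os.path.exists(path):
            os.mkfifo(path)
    args = build_ffmpeg_args(cfg, video_fifo, audio_fifo, rtmp_url)
    return subprocess.Popen(args)
```

Each write to the video pipe should be one whole frame of `i420_frame_bytes(width, height)` bytes with any row padding removed. Opening a named pipe for writing blocks until a reader opens it, so it is safer to feed the two pipes from separate threads. This sketch covers RTMP only; a WebRTC destination would need a different output stage, typically with Opus audio instead of AAC.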

Use this pattern when you need to relay captured session media to an external live-streaming destination.
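
An external destination can accept data more slowly than the session produces it, so a relay usually needs a buffer between capture and output. A minimal sketch, assuming frames arrive on a capture thread as byte buffers and that dropping the oldest frame is preferable to stalling capture; `FrameBuffer`, `drain`, and the drop policy are hypothetical, not SDK features.

```python
import threading
from collections import deque
from typing import BinaryIO, Optional


class FrameBuffer:
    """Hypothetical bounded queue that discards the oldest frame when full."""

    def __init__(self, capacity: int) -> None:
        self._frames = deque(maxlen=capacity)
        self._cond = threading.Condition()
        self._closed = False
        self.dropped = 0

    def push(self, frame: bytes) -> None:
        """Call from the capture thread; never waits on the output."""
        with self._cond:
            if len(self._frames) == self._frames.maxlen:
                self.dropped += 1  # append() below evicts the oldest frame
            # bytes() copies mutable buffers (assumption: the caller may reuse them).
            self._frames.append(bytes(frame))
            self._cond.notify()

    def pop(self) -> Optional[bytes]:
        """Wait for a frame; return None once closed and empty."""
        with self._cond:
            self._cond.wait_for(lambda: self._frames or self._closed)
            return self._frames.popleft() if self._frames else None

    def close(self) -> None:
        """Signal that no more frames will arrive."""
        with self._cond:
            self._closed = True
            self._cond.notify_all()


def drain(buffer: FrameBuffer, sink: BinaryIO) -> None:
    """Run on a writer thread; copy frames to the encoder input until closed."""
    while True:
        frame = buffer.pop()
        if frame is None:
            break
        sink.write(frame)  # may block if the encoder or network is slow
    sink.flush()
```

Bounding the queue caps both memory use and added latency. If the encoder assumes a constant frame rate, dropped video frames can shift video against audio, so the `dropped` counter is worth monitoring.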
