# Qt/GTK Integration (Linux)

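For native UI apps built with Qt or GTK:

- tie SDK initialization and session join to your app lifecycle, and leave and clean up on shutdown
- render received video frames into your window surface
- touch widgets only from the UI thread: Qt widgets and GTK are not thread-safe, so marshal any SDK callback that arrives on another thread onto the main loop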
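
The rendering and threading steps can be sketched as a single-slot mailbox that keeps only the newest frame and hands it to the UI thread. This is a minimal, toolkit-neutral sketch, assuming frames may arrive on a non-UI thread and that the SDK's buffer is copied before its callback returns. `Frame`, `LatestFrameMailbox`, `UiPoster`, and `Presenter` are hypothetical names, not SDK types.

```cpp
#include <cassert>
#include <cstdint>
#include <functional>
#include <mutex>
#include <utility>
#include <vector>

// Hypothetical frame type: an owned copy of the pixels (not an SDK struct).
struct Frame {
    int width;
    int height;
    std::vector<std::uint8_t> pixels;
};

// Hypothetical helper: holds only the most recent frame for the UI thread.
class LatestFrameMailbox {
public:
    // Queues a task on the UI main loop (toolkit-specific, supplied by the app).
    using UiPoster = std::function<void(std::function<void()>)>;
    // Runs on the UI thread: stores the frame and requests a repaint.
    using Presenter = std::function<void(Frame)>;

    LatestFrameMailbox(UiPoster post, Presenter present)
        : post_(std::move(post)), present_(std::move(present)) {
        assert(post_ && present_);
    }

    // Safe to call from any thread; replaces a frame not yet presented.
    void submit(Frame frame) {
        bool schedule = false;
        {
            std::lock_guard<std::mutex> lock(mutex_);
            schedule = !has_pending_;  // only the first pending frame posts a task
            pending_ = std::move(frame);
            has_pending_ = true;
        }
        // Assumption: the mailbox outlives every task it posts.
        if (schedule) post_([this] { drain(); });
    }

private:
    // Runs on the UI thread; presents outside the lock so submit() is not blocked.
    void drain() {
        Frame frame{};
        {
            std::lock_guard<std::mutex> lock(mutex_);
            if (!has_pending_) return;
            frame = std::move(pending_);
            has_pending_ = false;
        }
        present_(std::move(frame));
    }

    UiPoster post_;
    Presenter present_;
    std::mutex mutex_;
    Frame pending_{};
    bool has_pending_ = false;
};
```

In Qt, the poster could wrap `QMetaObject::invokeMethod` with `Qt::QueuedConnection` and the presenter could call `QWidget::update()`; in GTK, `g_idle_add` and `gtk_widget_queue_draw` fill the same roles. Dropping stale frames keeps the event queue bounded when the UI paints more slowly than video arrives.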

Use this pattern when you are embedding the Linux SDK into an existing native desktop UI.
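
Because the existing app already owns startup and shutdown, one option is a small controller that enforces the order initialize, join, leave, clean up. This is a minimal sketch, assuming the real SDK calls are wrapped behind a hypothetical `VideoBackend` interface; its method names and the synchronous `bool` results are assumptions, not the SDK's API.

```cpp
#include <cassert>
#include <string>

// Hypothetical wrapper around the real SDK calls (names are assumptions).
class VideoBackend {
public:
    virtual ~VideoBackend() = default;
    virtual bool initialize() = 0;
    virtual bool join(const std::string& session) = 0;
    virtual void leave() = 0;
    virtual void cleanup() = 0;
};

// Hypothetical controller; assumes it is used from the UI thread only
// and that the backend outlives it.
class SessionController {
public:
    enum class State { Stopped, Ready, Joined };

    explicit SessionController(VideoBackend& backend) : backend_(backend) {}
    SessionController(const SessionController&) = delete;
    SessionController& operator=(const SessionController&) = delete;

    // Tears down whatever is still active when the controller goes away.
    ~SessionController() {
        shutdown();
        assert(state_ == State::Stopped);
    }

    // Initializes once; later calls report success without re-initializing.
    bool start() {
        if (state_ == State::Stopped && backend_.initialize()) state_ = State::Ready;
        return state_ != State::Stopped;
    }

    // Refuses to join before start() or while already in a session.
    bool join(const std::string& session) {
        if (state_ != State::Ready || !backend_.join(session)) return false;
        state_ = State::Joined;
        return true;
    }

    void leave() {
        if (state_ != State::Joined) return;
        backend_.leave();
        state_ = State::Ready;
    }

    // Idempotent: leaves first, then releases the SDK.
    void shutdown() {
        leave();
        if (state_ != State::Ready) return;
        backend_.cleanup();
        state_ = State::Stopped;
    }

    State state() const { return state_; }

private:
    VideoBackend& backend_;
    State state_ = State::Stopped;
};
```

`shutdown()` could be connected to `QCoreApplication::aboutToQuit` in Qt or to the `GApplication` `shutdown` signal in GTK. If the SDK reports join results through a callback, add an intermediate joining state and move to `Joined` only when that callback arrives.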
