# Raw Audio Capture (Linux)

Use raw audio capture when you need:

- transcription
- speaker diarization (who spoke when)
- audio analytics

This pattern is a minimal starting point for capturing audio and passing it to downstream analysis.
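
One way to structure the capture side is sketched here, without calling any SDK functions. It assumes your raw audio callback gives you a byte buffer of 16-bit little-endian mono PCM at a known sample rate, plus some speaker identifier; confirm the actual format against the SDK documentation. `AudioCapture`, `onFrame`, `rms`, `toWav`, and `speaker` are hypothetical names, not SDK APIs.

```cpp
#include <cassert>
#include <cmath>
#include <cstddef>
#include <cstdint>
#include <map>
#include <mutex>
#include <string>
#include <vector>

// Hypothetical helper (not an SDK class): buffers PCM samples per speaker.
// Assumption: input is 16-bit little-endian mono PCM.
class AudioCapture {
public:
    explicit AudioCapture(std::uint32_t sampleRate) : sampleRate_(sampleRate) {
        assert(sampleRate > 0);
    }

    // Call this from your audio callback. It copies the samples, so the
    // caller's buffer does not need to outlive the call.
    void onFrame(const std::string& speaker, const char* data, std::size_t len) {
        std::lock_guard<std::mutex> lock(mutex_);
        auto& samples = tracks_[speaker];
        for (std::size_t i = 0; i + 1 < len; i += 2) {  // a trailing odd byte is dropped
            const auto lo = static_cast<unsigned char>(data[i]);
            const auto hi = static_cast<unsigned char>(data[i + 1]);
            samples.push_back(static_cast<std::int16_t>(lo | (hi << 8)));
        }
    }

    // Root-mean-square level in [0, 1]; returns 0 for an unknown or empty track.
    double rms(const std::string& speaker) const {
        std::lock_guard<std::mutex> lock(mutex_);
        const auto it = tracks_.find(speaker);
        if (it == tracks_.end() || it->second.empty()) return 0.0;
        double sum = 0.0;
        for (const std::int16_t s : it->second) {
            const double x = s / 32768.0;
            sum += x * x;
        }
        return std::sqrt(sum / static_cast<double>(it->second.size()));
    }

    // Serializes one track as a WAV file image: 44-byte header, then samples.
    std::vector<std::uint8_t> toWav(const std::string& speaker) const {
        std::lock_guard<std::mutex> lock(mutex_);
        const auto it = tracks_.find(speaker);
        const std::size_t count = it == tracks_.end() ? 0 : it->second.size();
        const auto dataBytes = static_cast<std::uint32_t>(count * 2);

        std::vector<std::uint8_t> out;
        out.reserve(44 + dataBytes);
        auto tag = [&out](const char* s) { out.insert(out.end(), s, s + 4); };
        auto put = [&out](std::uint32_t v, int bytes) {  // little-endian integer
            for (int i = 0; i < bytes; ++i)
                out.push_back(static_cast<std::uint8_t>(v >> (8 * i)));
        };

        tag("RIFF");
        put(36 + dataBytes, 4);   // size of everything after this field
        tag("WAVE");
        tag("fmt ");
        put(16, 4);               // fmt chunk size
        put(1, 2);                // format 1 = PCM
        put(1, 2);                // mono
        put(sampleRate_, 4);
        put(sampleRate_ * 2, 4);  // bytes per second
        put(2, 2);                // bytes per sample frame
        put(16, 2);               // bits per sample
        tag("data");
        put(dataBytes, 4);
        if (count > 0)
            for (const std::int16_t s : it->second)
                put(static_cast<std::uint16_t>(s), 2);
        return out;
    }

private:
    std::uint32_t sampleRate_;
    mutable std::mutex mutex_;  // in case callbacks arrive on another thread
    std::map<std::string, std::vector<std::int16_t>> tracks_;
};
```

Keeping one track per speaker simplifies diarization, `toWav` produces a file a transcription tool can typically read, and `rms` stands in for a basic analytics metric. This sketch keeps all audio in memory, so a long session would need to flush tracks to disk or stream them onward.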
