# Raw Video Capture (Linux)

Use raw video capture when you need access to individual video frames for:

- recording/transcoding
- computer vision
- streaming to a third party

Treat this pattern as a minimal starting point for frame capture and downstream processing.
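
A minimal sketch of the hand-off from capture to processing follows. It assumes frames arrive in a callback as tightly packed I420 planes (no row padding) and that those buffers are only valid during the callback; check both assumptions against the SDK headers. `Frame`, `copyI420`, `FrameQueue`, and `drain` are hypothetical names, not Video SDK APIs.

```cpp
#include <cassert>
#include <condition_variable>
#include <cstddef>
#include <cstdint>
#include <deque>
#include <mutex>
#include <utility>
#include <vector>

// Hypothetical owned frame: Y, U, and V planes stored back to back.
struct Frame {
    int width = 0;
    int height = 0;
    std::vector<std::uint8_t> data;
};

// Hypothetical helper. Assumes tightly packed I420 planes (stride == plane width).
// Copies the planes so the frame outlives the callback's buffers.
Frame copyI420(const std::uint8_t* y, const std::uint8_t* u,
               const std::uint8_t* v, int width, int height) {
    const std::size_t lumaSize = static_cast<std::size_t>(width) * height;
    // Chroma planes are subsampled 2x in each dimension, rounded up.
    const std::size_t chromaSize =
        static_cast<std::size_t>((width + 1) / 2) * ((height + 1) / 2);
    Frame frame;
    frame.width = width;
    frame.height = height;
    frame.data.reserve(lumaSize + 2 * chromaSize);
    frame.data.insert(frame.data.end(), y, y + lumaSize);
    frame.data.insert(frame.data.end(), u, u + chromaSize);
    frame.data.insert(frame.data.end(), v, v + chromaSize);
    return frame;
}

// Hypothetical bounded queue that drops the oldest frame when full.
class FrameQueue {
public:
    explicit FrameQueue(std::size_t capacity) : capacity_(capacity) {
        assert(capacity > 0);
    }

    // Producer side: does not wait for space, so a slow consumer cannot stall it.
    void push(Frame frame) {
        {
            std::lock_guard<std::mutex> lock(mutex_);
            if (closed_) return;
            if (frames_.size() == capacity_) {
                frames_.pop_front();
                ++dropped_;
            }
            frames_.push_back(std::move(frame));
        }
        ready_.notify_one();
    }

    // Consumer side: blocks for a frame; returns false once closed and empty.
    bool pop(Frame& out) {
        std::unique_lock<std::mutex> lock(mutex_);
        ready_.wait(lock, [this] { return closed_ || !frames_.empty(); });
        if (frames_.empty()) return false;
        out = std::move(frames_.front());
        frames_.pop_front();
        return true;
    }

    // Rejects further pushes and wakes any waiting consumer.
    void close() {
        {
            std::lock_guard<std::mutex> lock(mutex_);
            closed_ = true;
        }
        ready_.notify_all();
    }

    std::size_t dropped() {
        std::lock_guard<std::mutex> lock(mutex_);
        return dropped_;
    }

private:
    std::size_t capacity_;
    std::size_t dropped_ = 0;
    bool closed_ = false;
    std::deque<Frame> frames_;
    std::mutex mutex_;
    std::condition_variable ready_;
};

// Hypothetical worker loop: passes each frame to `sink` until the queue closes.
template <typename Sink>
std::size_t drain(FrameQueue& queue, Sink sink) {
    std::size_t count = 0;
    for (Frame frame; queue.pop(frame); ++count) sink(frame);
    return count;
}
```

In this sketch the frame callback only calls `queue.push(copyI420(...))`, while a worker thread runs `drain` with a sink that writes, analyzes, or forwards each frame. Dropping the oldest frame favors low latency, which suits computer vision and streaming; for recording, a larger capacity and monitoring `dropped()` is likely the better trade-off.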
