# Session Join Pattern - Complete Working Example

## Overview

This guide provides a complete, working example of joining a Zoom Video SDK session on Linux, including JWT generation, session configuration, event handling, and cleanup.

## Prerequisites

```bash
# System dependencies
sudo apt update
sudo apt install -y build-essential gcc cmake libglib2.0-dev liblzma-dev \
    libxcb-image0 libxcb-keysyms1 libxcb-xfixes0 libxcb-xkb1 libxcb-shape0 \
    libxcb-shm0 libxcb-randr0 libxcb-xtest0 libgbm1 libxtst6 libgl1 libnss3 \
    libasound2 libpulse0

# For headless Linux
sudo apt install -y pulseaudio
mkdir -p ~/.config
echo "[General]" > ~/.config/zoomus.conf
echo "system.audio.type=default" >> ~/.config/zoomus.conf

# Create log directory
mkdir -p ~/.zoom/logs
```
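
To confirm the headless setup took effect, you can run a small preflight check. This minimal sketch assumes `zoomus.conf` parses as a plain INI file, and it checks only the config file and log directory created above. The `check_headless_setup` helper is hypothetical, not part of the SDK.

```python
import configparser
from pathlib import Path


def check_headless_setup(home):
    """Hypothetical helper: list problems with the files created in the prerequisites."""
    home = Path(home)
    problems = []

    # Assumption: zoomus.conf is INI-formatted ([General] section, key=value lines)
    parser = configparser.ConfigParser(interpolation=None, strict=False)

    # read() skips missing files and returns the list of paths it parsed
    if not parser.read(home / ".config" / "zoomus.conf"):
        problems.append("missing ~/.config/zoomus.conf")
    elif parser.get("General", "system.audio.type", fallback=None) != "default":
        problems.append("system.audio.type is not set to default")

    if not (home / ".zoom" / "logs").is_dir():
        problems.append("missing ~/.zoom/logs")

    return problems


if __name__ == "__main__":
    found = check_headless_setup(Path.home())
    print("\n".join(found) if found else "Headless setup looks complete")
```

Run it as the same user that runs the bot, because both paths are relative to that user's home directory.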

## JWT Token Generation

**CRITICAL**: You need a JWT to join a session. Generate it from your SDK key and secret, and set its `tpc` claim to the name of the session you will join.

### Using Python

```python
import jwt  # PyJWT: pip install PyJWT
import time

def generate_video_sdk_jwt(sdk_key, sdk_secret, session_name, role_type=1, session_key="", user_identity=""):
    iat = int(time.time()) - 30  # backdate 30 seconds to tolerate clock skew
    exp = iat + 60 * 60 * 2  # 2 hours
    
    payload = {
        "app_key": sdk_key,
        "iat": iat,
        "exp": exp,
        "tpc": session_name,
        "role_type": role_type,  # 0=participant, 1=host
    }
    
    if session_key:
        payload["session_key"] = session_key
    if user_identity:
        payload["user_identity"] = user_identity
    
    token = jwt.encode(payload, sdk_secret, algorithm="HS256")
    return token

# Usage
SDK_KEY = "YOUR_SDK_KEY"
SDK_SECRET = "YOUR_SDK_SECRET"
SESSION_NAME = "my-test-session"

jwt_token = generate_video_sdk_jwt(SDK_KEY, SDK_SECRET, SESSION_NAME, role_type=1)
print(f"JWT Token: {jwt_token}")
```

### Using Node.js

```javascript
const jwt = require('jsonwebtoken');

function generateVideoSDKJWT(sdkKey, sdkSecret, sessionName, roleType = 1) {
    const iat = Math.floor(Date.now() / 1000) - 30; // backdate 30 seconds to tolerate clock skew
    const exp = iat + 60 * 60 * 2; // 2 hours
    
    const payload = {
        app_key: sdkKey,
        iat: iat,
        exp: exp,
        tpc: sessionName,
        role_type: roleType // 0=participant, 1=host
    };
    
    return jwt.sign(payload, sdkSecret);
}

const SDK_KEY = "YOUR_SDK_KEY";
const SDK_SECRET = "YOUR_SDK_SECRET";
const SESSION_NAME = "my-test-session";

const jwtToken = generateVideoSDKJWT(SDK_KEY, SDK_SECRET, SESSION_NAME, 1);
console.log(`JWT Token: ${jwtToken}`);
```

## Complete C++ Implementation

### Header File: BotDelegate.h

```cpp
#ifndef BOT_DELEGATE_H
#define BOT_DELEGATE_H

#include "zoom_video_sdk_api.h"
#include "zoom_video_sdk_interface.h"
#include "zoom_video_sdk_delegate_interface.h"
#include <stdio.h>
#include <atomic>

USING_ZOOM_VIDEO_SDK_NAMESPACE

class BotDelegate : public IZoomVideoSDKDelegate {
public:
    BotDelegate() : running_(true) {}
    
    bool isRunning() const { return running_; }
    void stop() { running_ = false; }
    
    // Session events
    virtual void onSessionJoin() override;
    virtual void onSessionLeave() override;
    virtual void onError(ZoomVideoSDKErrors errorCode, int detailErrorCode) override;
    
    // User events
    virtual void onUserJoin(IZoomVideoSDKUserHelper* pUserHelper, 
                           IVideoSDKVector<IZoomVideoSDKUser*>* userList) override;
    virtual void onUserLeave(IZoomVideoSDKUserHelper* pUserHelper, 
                            IVideoSDKVector<IZoomVideoSDKUser*>* userList) override;
    virtual void onUserVideoStatusChanged(IZoomVideoSDKVideoHelper* pVideoHelper, 
                                         IVideoSDKVector<IZoomVideoSDKUser*>* userList) override;
    virtual void onUserAudioStatusChanged(IZoomVideoSDKAudioHelper* pAudioHelper, 
                                         IVideoSDKVector<IZoomVideoSDKUser*>* userList) override;
    
    // Password events
    virtual void onSessionNeedPassword(IZoomVideoSDKPasswordHandler* handler) override;
    virtual void onSessionPasswordWrong(IZoomVideoSDKPasswordHandler* handler) override;
    
    // Host/manager events
    virtual void onUserHostChanged(IZoomVideoSDKUserHelper* pUserHelper, 
                                  IZoomVideoSDKUser* pUser) override;
    virtual void onUserManagerChanged(IZoomVideoSDKUser* pUser) override;
    virtual void onUserNameChanged(IZoomVideoSDKUser* pUser) override;
    
    // Audio raw data (optional)
    virtual void onMixedAudioRawDataReceived(AudioRawData* data_) override;
    virtual void onOneWayAudioRawDataReceived(AudioRawData* data_, 
                                             IZoomVideoSDKUser* pUser) override;
    
    // Minimal stubs for required callbacks
    virtual void onUserShareStatusChanged(IZoomVideoSDKShareHelper*, IZoomVideoSDKUser*, 
                                         IZoomVideoSDKShareAction*) override {}
    virtual void onLiveStreamStatusChanged(IZoomVideoSDKLiveStreamHelper*, 
                                          ZoomVideoSDKLiveStreamStatus) override {}
    virtual void onCloudRecordingStatus(RecordingStatus, IZoomVideoSDKRecordingConsentHandler*) override {}
    virtual void onHostAskUnmute() override {}
    virtual void onUserActiveAudioChanged(IZoomVideoSDKAudioHelper*, IVideoSDKVector<IZoomVideoSDKUser*>*) override {}
    virtual void onSessionNeedPassword(IZoomVideoSDKPasswordHandler*) override {}
    virtual void onSessionPasswordWrong(IZoomVideoSDKPasswordHandler*) override {}
    virtual void onMixedAudioRawDataReceived(AudioRawData*) override {}
    virtual void onOneWayAudioRawDataReceived(AudioRawData*, IZoomVideoSDKUser*) override {}
    virtual void onShareAudioRawDataReceived(AudioRawData*) override {}
    virtual void onUserRecordingConsent(IZoomVideoSDKUser*) override {}
    virtual void onCommandReceived(IZoomVideoSDKUser*, const zchar_t*) override {}
    virtual void onCommandChannelConnectResult(bool) override {}
    virtual void onChatNewMessageNotify(IZoomVideoSDKChatHelper*, IZoomVideoSDKChatMessage*) override {}
    virtual void onChatMsgDeleteNotification(IZoomVideoSDKChatHelper*, const zchar_t*, 
                                            ZoomVideoSDKChatMessageDeleteType) override {}
    virtual void onShareContentChanged(IZoomVideoSDKShareHelper*, IZoomVideoSDKUser*, 
                                      IZoomVideoSDKShareAction*) override {}
    virtual void onLiveTranscriptionStatus(ZoomVideoSDKLiveTranscriptionStatus) override {}
    virtual void onLiveTranscriptionMsgReceived(const zchar_t*, IZoomVideoSDKUser*, 
                                               ZoomVideoSDKLiveTranscriptionOperationType) override {}
    virtual void onLiveTranscriptionMsgInfoReceived(ILiveTranscriptionMessageInfo*) override {}
    virtual void onLiveTranscriptionMsgError(ILiveTranscriptionLanguage*, 
                                            ILiveTranscriptionLanguage*) override {}
    virtual void onOriginalLanguageMsgReceived(ILiveTranscriptionMessageInfo*) override {}
    virtual void onInviteByPhoneStatus(PhoneStatus, PhoneFailedReason) override {}
    virtual void onCalloutJoinSuccess(IZoomVideoSDKUser*, const zchar_t*) override {}
    virtual void onCameraControlRequestResult(IZoomVideoSDKUser*, bool) override {}
    virtual void onCameraControlRequestReceived(IZoomVideoSDKUser*, ZoomVideoSDKCameraControlRequestType, 
                                               IZoomVideoSDKCameraControlRequestHandler*) override {}
    virtual void onProxyDetectComplete() override {}
    virtual void onProxySettingNotification(IZoomVideoSDKProxySettingHandler*) override {}
    virtual void onSSLCertVerifiedFailNotification(IZoomVideoSDKSSLCertificateInfo*) override {}
    virtual void onVideoAlphaChannelStatusChanged(bool) override {}
    virtual void onMultiCameraStreamStatusChanged(ZoomVideoSDKMultiCameraStreamStatus, 
                                                 IZoomVideoSDKUser*, IZoomVideoSDKRawDataPipe*) override {}
    virtual void onUserVideoNetworkStatusChanged(ZoomVideoSDKNetworkStatus, IZoomVideoSDKUser*) override {}
    virtual void onChatPrivilegeChanged(IZoomVideoSDKChatHelper*, ZoomVideoSDKChatPrivilegeType) override {}
    virtual void onVideoCanvasSubscribeFail(ZoomVideoSDKSubscribeFailReason, IZoomVideoSDKUser*, void*) override {}
    virtual void onShareCanvasSubscribeFail(ZoomVideoSDKSubscribeFailReason, IZoomVideoSDKUser*, void*) override {}
    
private:
    std::atomic<bool> running_;
};

#endif // BOT_DELEGATE_H
```

### Implementation File: BotDelegate.cpp

```cpp
#include "BotDelegate.h"

// Defined in main.cpp
extern IZoomVideoSDK* video_sdk_obj;

void BotDelegate::onSessionJoin() {
    printf("[EVENT] Session joined successfully!\n");
    
    // Get session info
    IZoomVideoSDKSession* session = video_sdk_obj->getSessionInfo();
    if (session) {
        printf("  Session Name: %s\n", session->getSessionName());
        printf("  Session ID: %s\n", session->getSessionID());
        
        // Get myself
        IZoomVideoSDKUser* myself = session->getMyself();
        if (myself) {
            printf("  My Name: %s\n", myself->getUserName());
            printf("  Is Host: %s\n", myself->isHost() ? "Yes" : "No");
        }
    }
    
    // Start audio
    IZoomVideoSDKAudioHelper* audio = video_sdk_obj->getAudioHelper();
    if (audio) {
        ZoomVideoSDKErrors err = audio->startAudio();
        if (err == ZoomVideoSDKErrors_Success) {
            printf("  Audio started\n");
            
            // Subscribe to raw audio (optional)
            audio->subscribe();
        } else {
            printf("  Failed to start audio: %d\n", err);
        }
    }
}

void BotDelegate::onSessionLeave() {
    printf("[EVENT] Session left\n");
    running_ = false;
}

void BotDelegate::onError(ZoomVideoSDKErrors errorCode, int detailErrorCode) {
    printf("[ERROR] Error occurred: %d, Detail: %d\n", errorCode, detailErrorCode);
    
    // Common errors
    switch (errorCode) {
        case ZoomVideoSDKErrors_Auth_Error:
            printf("  Authentication failed - check JWT token\n");
            break;
        case ZoomVideoSDKErrors_Auth_Wrong_Key_or_Secret:
            printf("  Wrong SDK key or secret\n");
            break;
        case ZoomVideoSDKErrors_Session_Join_Failed:
            printf("  Failed to join session\n");
            break;
        case ZoomVideoSDKErrors_Session_Need_Password:
            printf("  Session requires password\n");
            break;
        case ZoomVideoSDKErrors_Session_Password_Wrong:
            printf("  Wrong session password\n");
            break;
        default:
            break;
    }
}

void BotDelegate::onUserJoin(IZoomVideoSDKUserHelper* pUserHelper, 
                            IVideoSDKVector<IZoomVideoSDKUser*>* userList) {
    if (!userList) return;
    
    int count = userList->GetCount();
    printf("[EVENT] %d user(s) joined\n", count);
    
    for (int i = 0; i < count; i++) {
        IZoomVideoSDKUser* user = userList->GetItem(i);
        if (user) {
            printf("  User: %s\n", user->getUserName());
        }
    }
}

void BotDelegate::onUserLeave(IZoomVideoSDKUserHelper* pUserHelper, 
                             IVideoSDKVector<IZoomVideoSDKUser*>* userList) {
    if (!userList) return;
    
    int count = userList->GetCount();
    printf("[EVENT] %d user(s) left\n", count);
    
    for (int i = 0; i < count; i++) {
        IZoomVideoSDKUser* user = userList->GetItem(i);
        if (user) {
            printf("  User: %s\n", user->getUserName());
        }
    }
}

void BotDelegate::onUserVideoStatusChanged(IZoomVideoSDKVideoHelper* pVideoHelper, 
                                          IVideoSDKVector<IZoomVideoSDKUser*>* userList) {
    if (!userList) return;
    
    int count = userList->GetCount();
    for (int i = 0; i < count; i++) {
        IZoomVideoSDKUser* user = userList->GetItem(i);
        if (user) {
            printf("[EVENT] Video status changed for: %s\n", user->getUserName());
            // Subscribe to video here if needed
        }
    }
}

void BotDelegate::onUserAudioStatusChanged(IZoomVideoSDKAudioHelper* pAudioHelper, 
                                          IVideoSDKVector<IZoomVideoSDKUser*>* userList) {
    if (!userList) return;
    
    int count = userList->GetCount();
    for (int i = 0; i < count; i++) {
        IZoomVideoSDKUser* user = userList->GetItem(i);
        if (user) {
            IZoomVideoSDKAudioStatus* audioStatus = user->getAudioStatus();
            if (audioStatus) {
                printf("[EVENT] Audio status for %s: Muted=%s\n", 
                      user->getUserName(), 
                      audioStatus->isMuted() ? "Yes" : "No");
            }
        }
    }
}

void BotDelegate::onSessionNeedPassword(IZoomVideoSDKPasswordHandler* handler) {
    printf("[EVENT] Session requires password\n");
    // Provide password if available
    // handler->inputSessionPassword("password");
    // Or leave without password
    // handler->leaveSessionIgnorePassword();
}

void BotDelegate::onSessionPasswordWrong(IZoomVideoSDKPasswordHandler* handler) {
    printf("[EVENT] Wrong session password\n");
    // Retry with correct password or leave
    // handler->inputSessionPassword("correct-password");
    // handler->leaveSessionIgnorePassword();
}

void BotDelegate::onUserHostChanged(IZoomVideoSDKUserHelper* pUserHelper, 
                                   IZoomVideoSDKUser* pUser) {
    if (pUser) {
        printf("[EVENT] Host changed to: %s\n", pUser->getUserName());
    }
}

void BotDelegate::onUserManagerChanged(IZoomVideoSDKUser* pUser) {
    if (pUser) {
        printf("[EVENT] Manager changed: %s (Is Manager: %s)\n", 
              pUser->getUserName(), 
              pUser->isManager() ? "Yes" : "No");
    }
}

void BotDelegate::onUserNameChanged(IZoomVideoSDKUser* pUser) {
    if (pUser) {
        printf("[EVENT] User name changed to: %s\n", pUser->getUserName());
    }
}

void BotDelegate::onMixedAudioRawDataReceived(AudioRawData* data_) {
    // Process mixed audio (all participants)
    // char* buffer = data_->GetBuffer();
    // unsigned int len = data_->GetBufferLen();
    // unsigned int sampleRate = data_->GetSampleRate();
}

void BotDelegate::onOneWayAudioRawDataReceived(AudioRawData* data_, 
                                              IZoomVideoSDKUser* pUser) {
    // Process per-user audio
    // if (pUser) {
    //     printf("Audio from: %s\n", pUser->getUserName());
    // }
}
```

### Main File: main.cpp

**IMPORTANT**: The SDK uses Qt/GLib internally to dispatch events, so you MUST run a GLib main loop. A `while (running) { sleep(); }` loop will NOT dispatch SDK events, and callbacks like `onSessionJoin` will never fire. See [Common Issues](../troubleshooting/common-issues.md) for details.

```cpp
#include "BotDelegate.h"
#include <glib.h>
#include <thread>
#include <chrono>
#include <signal.h>

IZoomVideoSDK* video_sdk_obj = nullptr;
BotDelegate* delegate = nullptr;
static GMainLoop* g_loop = nullptr;

// GLib timeout callback - checks if bot should stop
static gboolean glib_timeout_callback(gpointer data) {
    BotDelegate* del = static_cast<BotDelegate*>(data);
    if (!del->isRunning()) {
        g_main_loop_quit(g_loop);
        return FALSE;  // Remove this timeout source
    }
    return TRUE;  // Keep checking
}

void signalHandler(int signum) {
    printf("\nReceived signal %d, cleaning up...\n", signum);
    if (delegate) {
        delegate->stop();
    }
    if (g_loop) {
        g_main_loop_quit(g_loop);
    }
}

int main(int argc, char* argv[]) {
    // Check arguments
    if (argc < 4) {
        printf("Usage: %s <session_name> <user_name> <jwt_token> [session_password]\n", argv[0]);
        return 1;
    }
    
    const char* sessionName = argv[1];
    const char* userName = argv[2];
    const char* jwtToken = argv[3];
    const char* sessionPassword = (argc >= 5) ? argv[4] : "";
    
    // Setup signal handlers
    signal(SIGINT, signalHandler);
    signal(SIGTERM, signalHandler);
    
    printf("Zoom Video SDK Bot\n");
    printf("==================\n");
    printf("Session: %s\n", sessionName);
    printf("User: %s\n", userName);
    printf("\n");
    
    // 1. Create SDK object
    video_sdk_obj = CreateZoomVideoSDKObj();
    if (!video_sdk_obj) {
        printf("Failed to create SDK object\n");
        return 1;
    }
    
    // 2. Initialize SDK
    ZoomVideoSDKInitParams init_params;
    init_params.domain = "https://zoom.us";
    init_params.enableLog = true;
    init_params.logFilePrefix = "bot";
    init_params.videoRawDataMemoryMode = ZoomVideoSDKRawDataMemoryModeHeap;
    init_params.shareRawDataMemoryMode = ZoomVideoSDKRawDataMemoryModeHeap;
    init_params.audioRawDataMemoryMode = ZoomVideoSDKRawDataMemoryModeHeap;
    init_params.enableIndirectRawdata = false;
    
    ZoomVideoSDKErrors err = video_sdk_obj->initialize(init_params);
    if (err != ZoomVideoSDKErrors_Success) {
        printf("Failed to initialize SDK: %d\n", err);
        DestroyZoomVideoSDKObj();
        return 1;
    }
    
    printf("SDK initialized\n");
    
    // 3. Add delegate
    delegate = new BotDelegate();
    video_sdk_obj->addListener(delegate);
    
    // 4. Configure session context
    ZoomVideoSDKSessionContext session_context;
    session_context.sessionName = sessionName;
    session_context.sessionPassword = sessionPassword;
    session_context.userName = userName;
    session_context.token = jwtToken;
    session_context.sessionIdleTimeoutMins = 40;
    session_context.autoLoadMutliStream = true;
    session_context.videoOption.localVideoOn = false;  // Headless bot
    session_context.audioOption.connect = true;
    session_context.audioOption.mute = false;
    
    // For headless Linux: Virtual audio speaker
    // Uncomment if you have implemented VirtualSpeaker class
    // session_context.virtualAudioSpeaker = new VirtualSpeaker();
    
    // 5. Join session
    printf("Joining session...\n");
    IZoomVideoSDKSession* session = video_sdk_obj->joinSession(session_context);
    
    if (!session) {
        printf("Failed to join session\n");
        video_sdk_obj->cleanup();
        DestroyZoomVideoSDKObj();
        delete delegate;
        return 1;
    }
    
    // 6. GLib main loop - REQUIRED for SDK event dispatching
    // A while/sleep loop does NOT work: SDK callbacks never fire without GLib.
    printf("Bot is running. Press Ctrl+C to exit.\n\n");
    
    g_loop = g_main_loop_new(NULL, FALSE);
    g_timeout_add(100, glib_timeout_callback, delegate);
    g_main_loop_run(g_loop);  // Blocks here, SDK events dispatch on this thread
    g_main_loop_unref(g_loop);
    
    // 7. Cleanup
    printf("\nCleaning up...\n");
    
    if (video_sdk_obj->isInSession()) {
        video_sdk_obj->leaveSession(false);
        
        // Wait a bit for leave to complete
        std::this_thread::sleep_for(std::chrono::milliseconds(500));
    }
    
    video_sdk_obj->cleanup();
    DestroyZoomVideoSDKObj();
    
    delete delegate;
    
    printf("Goodbye!\n");
    return 0;
}
```

## CMakeLists.txt

```cmake
cmake_minimum_required(VERSION 3.14)
project(ZoomVideoSDKBot VERSION 1.0.0 LANGUAGES CXX)

set(CMAKE_CXX_STANDARD 17)
set(CMAKE_CXX_STANDARD_REQUIRED ON)

find_package(PkgConfig REQUIRED)
pkg_check_modules(GLIB REQUIRED glib-2.0)

# SDK paths
include_directories(
    ${CMAKE_SOURCE_DIR}/include
    ${CMAKE_SOURCE_DIR}/include/zoom_video_sdk
    ${GLIB_INCLUDE_DIRS}
)

link_directories(${CMAKE_SOURCE_DIR}/lib/zoom_video_sdk)

# Source files
set(SOURCES 
    src/main.cpp
    src/BotDelegate.cpp
)

add_executable(${PROJECT_NAME} ${SOURCES})

target_link_libraries(${PROJECT_NAME}
    videosdk
    ${GLIB_LIBRARIES}
    pthread
)

set_target_properties(${PROJECT_NAME} PROPERTIES
    BUILD_RPATH "${CMAKE_SOURCE_DIR}/lib/zoom_video_sdk"
    INSTALL_RPATH "${CMAKE_SOURCE_DIR}/lib/zoom_video_sdk"
    RUNTIME_OUTPUT_DIRECTORY ${CMAKE_SOURCE_DIR}/bin
)
```

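## Build and Run

These steps run CMake inside the extracted SDK directory. They assume `CMakeLists.txt` is in that directory, the sources are in `src/`, and the SDK headers and libraries are in `include/zoom_video_sdk` and `lib/zoom_video_sdk`, as `CMakeLists.txt` expects.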

```bash
# 1. Extract SDK
tar -xf zoom-video-sdk-linux_x86_64.tar.xz
cd zoom-video-sdk-linux_x86_64

# 2. Copy Qt5 libraries and create symlinks
cp -r samples/qt_libs/Qt/lib/* lib/
cd lib
for lib in libQt5*.so.5; do
    ln -sf "$lib" "${lib%.5}"
done
cd ..

# 3. Build
mkdir build && cd build
cmake ..
make

# 4. Generate a JWT with the Python script above.
#    Set SESSION_NAME to "test-session" so the tpc claim matches the run command.
JWT_TOKEN="your.jwt.token.here"

# 5. Run
cd ../bin
export LD_LIBRARY_PATH=$LD_LIBRARY_PATH:../lib/zoom_video_sdk
./ZoomVideoSDKBot "test-session" "Linux Bot" "$JWT_TOKEN"
```

## Testing

```bash
# Test with password
./ZoomVideoSDKBot "test-session" "Bot" "$JWT_TOKEN" "password123"

# Test as host (role_type=1 in JWT)
./ZoomVideoSDKBot "host-session" "Host Bot" "$HOST_JWT_TOKEN"

# Test as participant (role_type=0 in JWT)
./ZoomVideoSDKBot "join-session" "Participant Bot" "$PARTICIPANT_JWT_TOKEN"
```
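
Each command above needs its own token, because `tpc` must match the session name and `role_type` selects host or participant. This minimal sketch mints all three shell variables. It uses the same claims as the generators earlier in this guide, but signs HS256 with the standard library instead of PyJWT. The helper names and the `role_type` of 1 for the password test are assumptions.

```python
import base64
import hashlib
import hmac
import json
import time

# Shell variable -> (session name, role_type). Role 1 for JWT_TOKEN is an assumption.
TEST_CASES = {
    "JWT_TOKEN": ("test-session", 1),
    "HOST_JWT_TOKEN": ("host-session", 1),
    "PARTICIPANT_JWT_TOKEN": ("join-session", 0),
}


def b64url(data):
    """Base64url without padding, as used in JWT segments."""
    return base64.urlsafe_b64encode(data).rstrip(b"=").decode("ascii")


def make_token(sdk_key, sdk_secret, session_name, role_type):
    """Hypothetical helper: build header.payload.signature with HMAC-SHA256."""
    iat = int(time.time()) - 30
    header = {"alg": "HS256", "typ": "JWT"}
    payload = {
        "app_key": sdk_key,
        "iat": iat,
        "exp": iat + 60 * 60 * 2,
        "tpc": session_name,
        "role_type": role_type,
    }
    signing_input = ".".join(
        b64url(json.dumps(part, separators=(",", ":")).encode()) for part in (header, payload)
    )
    signature = hmac.new(sdk_secret.encode(), signing_input.encode(), hashlib.sha256).digest()
    return f"{signing_input}.{b64url(signature)}"


def export_lines(sdk_key, sdk_secret):
    """Hypothetical helper: one shell export statement per test case."""
    return [
        f"export {name}={make_token(sdk_key, sdk_secret, session, role)}"
        for name, (session, role) in TEST_CASES.items()
    ]


if __name__ == "__main__":
    print("\n".join(export_lines("YOUR_SDK_KEY", "YOUR_SDK_SECRET")))
```

If you save it as `make_test_tokens.py` (a hypothetical filename), `eval "$(python3 make_test_tokens.py)"` sets the three variables in the current shell.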

## Common Issues

### Issue: Callbacks not firing

**Solution**: You MUST use a GLib main loop (`g_main_loop_run`). A `while/sleep` loop does not dispatch SDK events. See the main.cpp example above and [Common Issues](../troubleshooting/common-issues.md).
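
A toy model can show why sleeping is not enough. It assumes the SDK queues callbacks for the main thread instead of invoking them directly. `FakeSDK` and both loop functions are hypothetical stand-ins, and the Python queue replaces the GLib main context for illustration only.

```python
import queue
import threading
import time


class FakeSDK:
    """Hypothetical stand-in: a worker thread queues callbacks but never runs them."""

    def __init__(self):
        self.pending = queue.Queue()

    def join_session(self, on_join):
        threading.Thread(target=self.pending.put, args=(on_join,)).start()


def sleep_loop(seconds):
    """Like while/sleep: keeps the process alive but never reads the queue."""
    time.sleep(seconds)


def dispatch_loop(sdk, seconds):
    """Plays the role of g_main_loop_run: waits for queued callbacks and invokes them."""
    deadline = time.monotonic() + seconds
    while (remaining := deadline - time.monotonic()) > 0:
        try:
            callback = sdk.pending.get(timeout=remaining)
        except queue.Empty:
            break
        callback()


events = []
sdk = FakeSDK()
sdk.join_session(lambda: events.append("onSessionJoin"))

sleep_loop(0.2)
after_sleep = list(events)
print(after_sleep)  # []

dispatch_loop(sdk, 0.2)
print(events)  # ['onSessionJoin']
```

In this model, the event is produced either way. It reaches your code only when the main thread runs a loop that dispatches it.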

### Issue: "Failed to join session"

**Causes**:
1. Invalid JWT token
2. Session name doesn't match JWT `tpc` claim
3. Wrong SDK credentials
4. Expired token

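**Solution**: Decode the JWT payload, check that `tpc` matches the session name, `app_key` matches your SDK key, and `exp` is in the future, then regenerate the token.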
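
Most of these causes can be checked offline by decoding the token's payload segment. This minimal sketch assumes the claim names used by the generators in this guide. The `decode_payload` and `diagnose` helpers are hypothetical, and they do not verify the signature.

```python
import base64
import json
import sys
import time


def decode_payload(token):
    """Hypothetical helper: decode the middle JWT segment (no signature check)."""
    segment = token.split(".")[1]
    segment += "=" * (-len(segment) % 4)  # restore the stripped base64 padding
    return json.loads(base64.urlsafe_b64decode(segment))


def diagnose(token, session_name, sdk_key, now=None):
    """Hypothetical helper: list the join-failure causes visible in the payload."""
    try:
        claims = decode_payload(token)
    except (IndexError, ValueError):
        return ["token is not a decodable JWT"]
    if not isinstance(claims, dict):
        return ["token is not a decodable JWT"]

    now = time.time() if now is None else now
    problems = []
    if claims.get("tpc") != session_name:
        problems.append("tpc does not match the session name")
    if claims.get("app_key") != sdk_key:
        problems.append("app_key does not match the SDK key")
    if claims.get("exp", 0) <= now:
        problems.append("token is expired")
    return problems


if __name__ == "__main__" and len(sys.argv) == 4:
    # Arguments: <jwt_token> <session_name> <sdk_key>
    print(diagnose(sys.argv[1], sys.argv[2], sys.argv[3]) or "No payload problems found")
```

An empty result does not prove the token is valid, because a wrong SDK secret only affects the signature.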

### Issue: "Auth failed"

**Solution**: Check that the `SDK_KEY` and `SDK_SECRET` values used to generate the JWT match your SDK credentials.
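
One way to test the secret is to recompute the token's signature locally. This minimal sketch assumes the token was signed with HS256, as in the Python generator in this guide. `signature_matches` is a hypothetical helper.

```python
import base64
import hashlib
import hmac


def signature_matches(token, sdk_secret):
    """Hypothetical helper: True if sdk_secret reproduces the token's signature."""
    # Assumption: HS256, so the signature is HMAC-SHA256 over "header.payload"
    signing_input, _, signature = token.rpartition(".")
    digest = hmac.new(sdk_secret.encode(), signing_input.encode(), hashlib.sha256).digest()
    expected = base64.urlsafe_b64encode(digest).rstrip(b"=")
    return hmac.compare_digest(expected, signature.encode())
```

Call it with the secret from your SDK credentials. If it returns `False`, the token was likely signed with a different secret or altered while being copied.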

### Issue: No audio on headless Linux

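**Solution**: Set a virtual audio speaker before calling `joinSession`. `VirtualSpeaker` is a class you implement yourself; see [Virtual Audio/Video](virtual-audio-video.md).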
```cpp
session_context.virtualAudioSpeaker = new VirtualSpeaker();
```

---

## See Also

- **[SDK Architecture Pattern](../concepts/sdk-architecture-pattern.md)** - Universal pattern
- **[Raw Audio Capture](raw-audio-capture.md)** - Capture audio
- **[Raw Video Capture](raw-video-capture.md)** - Capture video
- **[Virtual Audio/Video](virtual-audio-video.md)** - Custom media injection
- **[Command Channel](command-channel.md)** - Custom command messaging with threading
