# Transcription (Linux)

Typical pattern:

- capture raw audio per user (if supported)
- feed the captured audio to an automatic speech recognition (ASR) engine
- optionally post the transcribed text back via chat or an external UI

Use this pattern when you need a simple speech-to-text pipeline on top of captured session audio.
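
A minimal, SDK-independent sketch of the pattern, written in Python for brevity: buffer audio per user, cut it into fixed-size chunks, and run ASR on a worker thread. It makes no Zoom Video SDK calls. `TranscriptionPipeline`, `on_audio`, `transcribe`, and `publish` are hypothetical names, the audio format is the Video SDK's 32 kHz, 16-bit mono PCM, and the 2-second chunk length is this example's own choice.

```python
import queue
import threading
from collections import defaultdict
from typing import Callable, Optional

# Format: 32 kHz, 16-bit (2-byte) mono PCM, cut into 2-second chunks.
SAMPLE_RATE = 32_000
BYTES_PER_SAMPLE = 2
CHUNK_SECONDS = 2
CHUNK_BYTES = SAMPLE_RATE * BYTES_PER_SAMPLE * CHUNK_SECONDS


class TranscriptionPipeline:
    """Hypothetical helper: per-user buffering -> ASR -> optional publish."""

    def __init__(
        self,
        transcribe: Callable[[bytes], str],  # hypothetical ASR hook
        publish: Optional[Callable[[str, str], None]] = None,  # hypothetical chat/UI hook
    ) -> None:
        self._transcribe = transcribe
        self._publish = publish
        self._buffers = defaultdict(bytearray)  # user_id -> pending PCM bytes
        self._lock = threading.Lock()
        self._chunks = queue.Queue()
        self.transcript = []  # (user_id, text) pairs in processing order
        self._worker = threading.Thread(target=self._run, daemon=True)
        self._worker.start()

    def on_audio(self, user_id: str, pcm: bytes) -> None:
        """Call from the audio capture path; only copies and enqueues."""
        with self._lock:
            buf = self._buffers[user_id]
            buf.extend(pcm)
            while len(buf) >= CHUNK_BYTES:
                self._chunks.put((user_id, bytes(buf[:CHUNK_BYTES])))
                del buf[:CHUNK_BYTES]

    def close(self) -> None:
        """Flush partial chunks, then wait for the worker to drain the queue."""
        with self._lock:
            for user_id, buf in self._buffers.items():
                if buf:
                    self._chunks.put((user_id, bytes(buf)))
            self._buffers.clear()
        self._chunks.put(None)  # sentinel that stops the worker
        self._worker.join()

    def _run(self) -> None:
        while True:
            item = self._chunks.get()
            if item is None:
                return
            user_id, pcm = item
            text = self._transcribe(pcm).strip()
            if not text:
                continue  # nothing recognized in this chunk
            self.transcript.append((user_id, text))
            if self._publish is not None:
                self._publish(user_id, text)


if __name__ == "__main__":
    # Stand-in ASR that reports the chunk size instead of recognizing speech.
    pipeline = TranscriptionPipeline(
        transcribe=lambda pcm: f"<{len(pcm)} bytes>",
        publish=lambda user, text: print(f"{user}: {text}"),
    )
    pipeline.on_audio("alice", bytes(CHUNK_BYTES + 1000))
    pipeline.on_audio("bob", bytes(500))
    pipeline.close()
```

One buffer per user keeps each line of text attributed to its speaker, and the queue keeps slow ASR requests off the thread that delivers audio. Fixed-size chunks can split a word in two, so a streaming ASR engine or silence-based segmentation may give better results.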
