# Virtual Audio/Video Injection (Linux)

Use injection when you need a bot participant that:

- plays a pre-recorded clip into the session
- generates audio/video programmatically
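
For audio, the two cases above can be sketched as one pipeline: obtain a PCM buffer (from a file or from a generator), then send it in small chunks at real-time speed. This is a minimal sketch using 16-bit mono PCM at 32 kHz in 20 ms chunks; check the SDK documentation for the formats it actually accepts. `AudioSink`, `load_raw_pcm`, `make_tone`, and `play_pcm` are hypothetical names, not SDK APIs. `AudioSink` stands in for whatever send call the SDK exposes.

```cpp
#include <algorithm>
#include <cassert>
#include <chrono>
#include <cmath>
#include <cstddef>
#include <cstdint>
#include <fstream>
#include <functional>
#include <string>
#include <thread>
#include <vector>

// 16-bit mono PCM, 32 kHz, sent in 20 ms chunks.
constexpr int kSampleRate = 32000;
constexpr int kChunkMs = 20;
constexpr std::size_t kSamplesPerChunk = kSampleRate * kChunkMs / 1000;

// Hypothetical: wraps the SDK's audio send call.
using AudioSink = std::function<void(const std::int16_t*, std::size_t)>;

// Hypothetical helper for a pre-recorded clip. Assumes a headerless file of
// 16-bit samples in host byte order; returns an empty buffer if unreadable.
std::vector<std::int16_t> load_raw_pcm(const std::string& path) {
    std::ifstream in(path, std::ios::binary);
    std::vector<std::int16_t> pcm;
    std::int16_t sample = 0;
    while (in.read(reinterpret_cast<char*>(&sample), sizeof sample)) {
        pcm.push_back(sample);
    }
    return pcm;
}

// Hypothetical helper for generated audio: a sine tone at moderate volume.
std::vector<std::int16_t> make_tone(double freq_hz, int duration_ms) {
    assert(duration_ms >= 0);
    const double pi = std::acos(-1.0);
    const std::size_t count =
        static_cast<std::size_t>(kSampleRate) * duration_ms / 1000;
    std::vector<std::int16_t> pcm(count);
    for (std::size_t i = 0; i < count; ++i) {
        const double t = static_cast<double>(i) / kSampleRate;
        pcm[i] = static_cast<std::int16_t>(
            std::lround(8000.0 * std::sin(2.0 * pi * freq_hz * t)));
    }
    return pcm;
}

// Hypothetical helper: sends fixed-size chunks paced to real time and
// returns how many chunks were sent. The last chunk is padded with silence.
std::size_t play_pcm(const std::vector<std::int16_t>& pcm,
                     const AudioSink& send) {
    auto deadline = std::chrono::steady_clock::now();
    std::size_t sent = 0;
    for (std::size_t off = 0; off < pcm.size(); off += kSamplesPerChunk) {
        std::vector<std::int16_t> chunk(kSamplesPerChunk, 0);
        const std::size_t n = std::min(kSamplesPerChunk, pcm.size() - off);
        std::copy_n(pcm.data() + off, n, chunk.data());
        send(chunk.data(), chunk.size());
        ++sent;
        // Advance an absolute deadline so timing error does not accumulate.
        deadline += std::chrono::milliseconds(kChunkMs);
        std::this_thread::sleep_until(deadline);
    }
    return sent;
}
```

Because both sources produce the same buffer type, `play_pcm(load_raw_pcm(path), sink)` and `play_pcm(make_tone(440.0, 1000), sink)` share the same send loop.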

With injection, the bot acts as a virtual microphone or camera: it supplies media to the session from a file or from code instead of capturing it from a physical device.
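
For generated video, one possible approach is to build raw frames in memory and send them at a fixed frame rate. This is a minimal sketch, assuming the SDK accepts I420 (planar YUV 4:2:0) frames with even dimensions; confirm the supported formats, resolutions, and frame rates in the SDK documentation. `VideoSink`, `make_i420_frame`, and `stream_frames` are hypothetical names, not SDK APIs.

```cpp
#include <cassert>
#include <chrono>
#include <cstddef>
#include <cstdint>
#include <functional>
#include <thread>
#include <vector>

// Hypothetical: wraps the SDK's video send call (buffer, width, height).
using VideoSink =
    std::function<void(const std::vector<std::uint8_t>&, int, int)>;

// Hypothetical helper. Assumes I420 layout: a full-size Y plane followed by
// quarter-size U and V planes. Draws a grayscale ramp that shifts each frame.
std::vector<std::uint8_t> make_i420_frame(int width, int height, int index) {
    assert(width > 0 && height > 0 && width % 2 == 0 && height % 2 == 0);
    const std::size_t luma = static_cast<std::size_t>(width) * height;
    // 128 is neutral chroma, so the U and V planes carry no color.
    std::vector<std::uint8_t> frame(luma + luma / 2, 128);
    for (int y = 0; y < height; ++y) {
        for (int x = 0; x < width; ++x) {
            // Keep luma within the limited range 16..235.
            frame[static_cast<std::size_t>(y) * width + x] =
                static_cast<std::uint8_t>(16 + (x + index) % 220);
        }
    }
    return frame;
}

// Hypothetical helper: sends frame_count frames paced at fps.
void stream_frames(int width, int height, int fps, int frame_count,
                   const VideoSink& send) {
    assert(fps > 0);
    const auto interval = std::chrono::microseconds(1000000 / fps);
    auto deadline = std::chrono::steady_clock::now();
    for (int i = 0; i < frame_count; ++i) {
        send(make_i420_frame(width, height, i), width, height);
        deadline += interval;
        std::this_thread::sleep_until(deadline);
    }
}
```

An I420 frame takes `width * height * 3 / 2` bytes, which is a useful size check before handing a buffer to the SDK. To play a pre-recorded clip instead, replace `make_i420_frame` with a decoder that outputs frames in the same layout.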
