---
name: video-sdk/linux
description: "Zoom Video SDK for Linux - C++ integration for video sessions, raw audio/video capture, screen sharing, recording, and real-time communication"
---

# Zoom Video SDK - Linux Development

Expert guidance for developing with the Zoom Video SDK on Linux. This SDK enables headless video conferencing bots, raw media capture/injection, cloud recording, live streaming, and real-time transcription.

- **Official Documentation**: <https://developers.zoom.us/docs/video-sdk/linux/>
- **API Reference**: <https://marketplacefront.zoom.us/sdk/custom/linux/>
- **Sample Repository**: <https://github.com/zoom/videosdk-linux-raw-recording-sample>

## SDK Overview

The Zoom Video SDK for Linux is a C++ library that provides:

- **Session Management**: Join/leave Video SDK sessions
- **Raw Data Access**: Capture raw audio/video frames (YUV420, PCM)
- **Raw Data Injection**: Send custom audio/video into sessions
- **Screen Sharing**: Share screens or inject custom share sources
- **Cloud Recording**: Record sessions to Zoom cloud
- **Live Streaming**: Stream to RTMP endpoints (YouTube, etc.)
- **Chat & Commands**: In-session messaging and command channels
- **Live Transcription**: Real-time speech-to-text
- **Subsessions**: Breakout room support
- **Whiteboard**: Collaborative whiteboard features
- **Annotations**: Screen share annotations

## Project Structure

```text
project/
├── CMakeLists.txt
├── config.json              # Session credentials
├── src/
│   ├── main.cpp
│   └── ZoomDelegate.cpp     # IZoomVideoSDKDelegate implementation
├── include/
│   └── zoom_video_sdk/      # SDK headers
│       ├── zoom_video_sdk_api.h
│       ├── zoom_video_sdk_interface.h
│       ├── zoom_video_sdk_delegate_interface.h
│       ├── zoom_video_sdk_def.h
│       └── helpers/         # Feature-specific interfaces
│           ├── zoom_video_sdk_audio_helper_interface.h
│           ├── zoom_video_sdk_audio_send_rawdata_interface.h  # Virtual audio
│           ├── zoom_video_sdk_video_helper_interface.h
│           ├── zoom_video_sdk_video_source_helper_interface.h # Video injection
│           └── zoom_video_sdk_user_helper_interface.h
├── lib/
│   └── zoom_video_sdk/      # SDK + Qt5 libraries
│       ├── libvideosdk.so   # Main SDK (from SDK tarball)
│       ├── libcml.so        # Required
│       ├── libmpg123.so     # Audio codec
│       ├── cpthost          # Host binary
│       ├── libQt5Core.so.5  # Qt5 dependencies (from sdk samples/qt_libs)
│       ├── libQt5Gui.so.5
│       ├── libQt5Network.so.5
│       ├── libQt5Qml.so.5
│       └── libQt5Quick.so.5
└── bin/                     # Build output
```

**CRITICAL**: The SDK requires Qt5 libraries. Copy them from the SDK samples (`qt_libs/Qt/lib/`) into `lib/zoom_video_sdk/` and create unversioned symlinks so the linker can find them:

```bash
cd lib/zoom_video_sdk
# Create an unversioned .so symlink for every bundled Qt5 library
for lib in libQt5*.so.5; do
    [ -e "$lib" ] || continue  # skip the literal pattern when nothing matches
    ln -sf "$lib" "${lib%.5}"
done
```

## Prerequisites

```bash
# System dependencies (apt-based distributions)
sudo apt update
# Compiler toolchain and CMake
sudo apt install -y build-essential gcc cmake
# GLib/LZMA development packages plus XCB, GL, NSS and audio libraries
sudo apt install -y libglib2.0-dev liblzma-dev libxcb-image0 libxcb-keysyms1 \
    libxcb-xfixes0 libxcb-xkb1 libxcb-shape0 libxcb-shm0 libxcb-randr0 \
    libxcb-xtest0 libgbm1 libxtst6 libgl1 libnss3 libasound2 libpulse0
# NOTE(review): package names may differ between distribution releases - confirm on your target

# Qt5 is bundled with the SDK - do NOT install system Qt5
# Copy the Qt5 libs from the SDK's samples/qt_libs/Qt/lib/ to your lib directory

# For headless Linux (no soundcard)
sudo apt install -y pulseaudio
# OR use a virtual audio speaker/mic in code (recommended)

# Create the log directory
mkdir -p ~/.zoom/logs
```

## CMakeLists.txt Template

```cmake
cmake_minimum_required(VERSION 3.14)
project(ZoomVideoSDKBot VERSION 1.0.0 LANGUAGES CXX)

set(CMAKE_CXX_STANDARD 17)
set(CMAKE_CXX_STANDARD_REQUIRED ON)

find_package(PkgConfig REQUIRED)
pkg_check_modules(GLIB REQUIRED glib-2.0)

# CRITICAL: Include both paths for nested SDK headers
include_directories(
    ${CMAKE_SOURCE_DIR}/include
    ${CMAKE_SOURCE_DIR}/include/zoom_video_sdk  # For helpers/ relative includes
    ${GLIB_INCLUDE_DIRS}
)

link_directories(${CMAKE_SOURCE_DIR}/lib/zoom_video_sdk)

set(SOURCES src/main.cpp src/ZoomDelegate.cpp)

add_executable(${PROJECT_NAME} ${SOURCES})

target_link_libraries(${PROJECT_NAME}
    videosdk
    ${GLIB_LIBRARIES}
    pthread
    Qt5Core Qt5Gui Qt5Network Qt5Qml Qt5Quick
)

set_target_properties(${PROJECT_NAME} PROPERTIES
    BUILD_RPATH "${CMAKE_SOURCE_DIR}/lib/zoom_video_sdk"
    INSTALL_RPATH "${CMAKE_SOURCE_DIR}/lib/zoom_video_sdk"
    RUNTIME_OUTPUT_DIRECTORY ${CMAKE_SOURCE_DIR}/bin
)
```

## Configuration

**config.json** (copy it into the `bin/` directory, next to the executable):

```json
{
    "session_name": "your-session-name",
    "token": "your.jwt.token",
    "session_psw": "optional-password"
}
```

**JWT Generation**: Generate the token with your Zoom Video SDK credentials from the [Zoom App Marketplace](https://marketplace.zoom.us).

## Core Implementation Pattern

### 1. SDK Initialization

```cpp
#include <cstdio>
#include <cstdlib>

#include "zoom_video_sdk_api.h"
#include "zoom_video_sdk_interface.h"
#include "zoom_video_sdk_delegate_interface.h"

USING_ZOOM_VIDEO_SDK_NAMESPACE

// Create the SDK object that all later calls go through
IZoomVideoSDK* video_sdk_obj = CreateZoomVideoSDKObj();
if (!video_sdk_obj) {
    fprintf(stderr, "Failed to create Zoom Video SDK object\n");
    std::exit(EXIT_FAILURE);
}

ZoomVideoSDKInitParams init_params;
init_params.domain = "https://zoom.us";
init_params.enableLog = true;
init_params.logFilePrefix = "my_bot";
// Use heap memory mode for video, share and audio raw data
init_params.videoRawDataMemoryMode = ZoomVideoSDKRawDataMemoryModeHeap;
init_params.shareRawDataMemoryMode = ZoomVideoSDKRawDataMemoryModeHeap;
init_params.audioRawDataMemoryMode = ZoomVideoSDKRawDataMemoryModeHeap;
init_params.enableIndirectRawdata = false;

// Stop here on failure instead of continuing with an uninitialized SDK
ZoomVideoSDKErrors err = video_sdk_obj->initialize(init_params);
if (err != ZoomVideoSDKErrors_Success) {
    fprintf(stderr, "SDK initialization failed: %d\n", static_cast<int>(err));
    std::exit(EXIT_FAILURE);
}
```

### 2. Session Join

```cpp
// Describe the session to join and the local audio/video state on entry
ZoomVideoSDKSessionContext session_context;
session_context.sessionName = "session-name";
session_context.sessionPassword = "password";
session_context.userName = "Linux Bot";
session_context.token = "jwt-token";
session_context.sessionIdleTimeoutMins = 40; // 0 = never timeout
// NOTE(review): "Mutli" is presumably the SDK's own spelling - confirm against the header
session_context.autoLoadMutliStream = true;
session_context.videoOption.localVideoOn = true;
session_context.audioOption.connect = true;
session_context.audioOption.mute = false;

// For headless Linux - use virtual audio.
// NOTE(review): this looks like your own IZoomVideoSDKVirtualAudioSpeaker implementation
// (src/ZoomVideoSDKVirtualAudioSpeaker.cpp), not an SDK-provided class - confirm
ZoomVideoSDKVirtualAudioSpeaker* vSpeaker = new ZoomVideoSDKVirtualAudioSpeaker();
session_context.virtualAudioSpeaker = vSpeaker;

// Check the returned pointer for null before using it
IZoomVideoSDKSession* session = video_sdk_obj->joinSession(session_context);
```

### 3. Event Delegate

```cpp
// Receives session events. Only a subset of the required callbacks is shown here.
class MyDelegate : public IZoomVideoSDKDelegate {
public:
    // Starts audio and subscribes to raw audio once the session is joined
    virtual void onSessionJoin() override {
        printf("Joined session!\n");
        IZoomVideoSDKAudioHelper* audioHelper = video_sdk_obj->getAudioHelper();
        if (audioHelper) {
            audioHelper->startAudio();
            audioHelper->subscribe();
        }
    }

    virtual void onSessionLeave() override {
        printf("Left session\n");
    }

    virtual void onError(ZoomVideoSDKErrors errorCode, int detailErrorCode) override {
        printf("Error: %d, Detail: %d\n", static_cast<int>(errorCode), detailErrorCode);
    }

    // Subscribes to each new user's video at 720p.
    // videoDelegate is defined by your application, outside this snippet.
    virtual void onUserJoin(IZoomVideoSDKUserHelper* pUserHelper,
                           IVideoSDKVector<IZoomVideoSDKUser*>* userList) override {
        if (!userList) {
            return;
        }
        int count = userList->GetCount();
        for (int i = 0; i < count; i++) {
            IZoomVideoSDKUser* user = userList->GetItem(i);
            if (!user) {
                continue;
            }
            // Skip users that have no video pipe instead of dereferencing null
            auto* pipe = user->GetVideoPipe();
            if (pipe) {
                pipe->subscribe(ZoomVideoSDKResolution_720P, videoDelegate);
            }
        }
    }

    // Handles mixed audio (all participants)
    virtual void onMixedAudioRawDataReceived(AudioRawData* data_) override {
        if (!data_) {
            return;
        }
        char* buffer = data_->GetBuffer();
        unsigned int len = data_->GetBufferLen();
        unsigned int sampleRate = data_->GetSampleRate();
        // Process PCM audio
    }

    // Handles audio from an individual user
    virtual void onOneWayAudioRawDataReceived(AudioRawData* data_,
                                              IZoomVideoSDKUser* pUser) override {
        // Process this user's audio
    }
};

video_sdk_obj->addListener(new MyDelegate());
```

## IZoomVideoSDKDelegate - CRITICAL Notes

**WARNING**: `IZoomVideoSDKDelegate` has many pure virtual methods. ALL must be implemented.

**VERSION SENSITIVITY**: The delegate interface changes between SDK versions:
- New callbacks are added, old ones may be removed
- Method signatures may change
- **ALWAYS check `zoom_video_sdk_delegate_interface.h` when upgrading SDK versions**

### Required Includes for Full Class Definitions

**VERSION SENSITIVITY**: Forward declarations in `zoom_video_sdk_def.h` may change. Always verify which helper headers contain full class definitions.

```cpp
// zoom_video_sdk_def.h only forward-declares classes!
// Include helper headers for actual implementations:
#include "zoom_video_sdk/helpers/zoom_video_sdk_user_helper_interface.h"    // IZoomVideoSDKUser full definition
#include "zoom_video_sdk/helpers/zoom_video_sdk_audio_send_rawdata_interface.h"  // Virtual audio classes
#include "zoom_video_sdk/helpers/zoom_video_sdk_video_source_helper_interface.h" // Video source/sender
#include "zoom_video_sdk/zoom_video_sdk_chat_message_interface.h"  // IZoomVideoSDKChatMessage
```

### SDK 2.4.12 Method Signature Examples

**VERSION SENSITIVITY**: Method signatures change between SDK versions. These are examples from 2.4.12 - **always verify against current SDK headers**.

| Example Change | SDK 2.4.12 Signature |
|----------------|----------------------|
| `onSessionLeave()` | `onSessionLeave(ZoomVideoSDKSessionLeaveReason reason)` (both exist) |
| `onUserShareStatusChanged(...)` | Takes `IZoomVideoSDKShareAction*` instead of `ZoomVideoSDKShareStatus, ZoomVideoSDKShareType` |
| `message->getSenderUser()` | Now `message->getSendUser()` |
| `info->getSpeaker()` | Now `info->getSpeakerName()` (returns `const zchar_t*` directly) |
| `sender->send()` | Now `sender->Send()` (capital S) |
| `user->getVideoStatus()` | Now `user->GetVideoPipe()->getVideoStatus()` |

### Required Empty Stub Callbacks

**VERSION SENSITIVITY**: Callbacks are added/removed between SDK versions. Check `zoom_video_sdk_delegate_interface.h` for the complete current list.

You must implement ALL of these callbacks (use an empty `{}` body for the ones you do not need):

```cpp
// Screen sharing
virtual void onUserShareStatusChanged(IZoomVideoSDKShareHelper*, IZoomVideoSDKUser*, IZoomVideoSDKShareAction*) override {}
virtual void onShareContentChanged(IZoomVideoSDKShareHelper*, IZoomVideoSDKUser*, IZoomVideoSDKShareAction*) override {}
virtual void onFailedToStartShare(IZoomVideoSDKShareHelper*, IZoomVideoSDKUser*) override {}
virtual void onShareSettingChanged(ZoomVideoSDKShareSetting) override {}
// Users, audio level and transcription language
virtual void onUserManagerChanged(IZoomVideoSDKUser*) override {}
virtual void onAudioLevelChanged(unsigned int, bool, IZoomVideoSDKUser*) override {}
virtual void onSpokenLanguageChanged(ILiveTranscriptionLanguage*) override {}
// Chat and file transfer
virtual void onChatPrivilegeChanged(IZoomVideoSDKChatHelper*, ZoomVideoSDKChatPrivilegeType) override {}
virtual void onSendFileStatus(IZoomVideoSDKSendFile*, const FileTransferStatus&) override {}
virtual void onReceiveFileStatus(IZoomVideoSDKReceiveFile*, const FileTransferStatus&) override {}
// Network status
virtual void onShareNetworkStatusChanged(ZoomVideoSDKNetworkStatus, bool) override {}
virtual void onUserNetworkStatusChanged(ZoomVideoSDKDataType, ZoomVideoSDKNetworkStatus, IZoomVideoSDKUser*) override {}
virtual void onUserOverallNetworkStatusChanged(ZoomVideoSDKNetworkStatus, IZoomVideoSDKUser*) override {}
// Annotations
virtual void onAnnotationHelperCleanUp(IZoomVideoSDKAnnotationHelper*) override {}
virtual void onAnnotationPrivilegeChange(IZoomVideoSDKUser*, IZoomVideoSDKShareAction*) override {}
virtual void onAnnotationHelperActived(void*) override {}
virtual void onAnnotationToolTypeChanged(IZoomVideoSDKAnnotationHelper*, void*, ZoomVideoSDKAnnotationToolType) override {}
// Video
virtual void onVideoAlphaChannelStatusChanged(bool) override {}
virtual void onSpotlightVideoChanged(IZoomVideoSDKVideoHelper*, IVideoSDKVector<IZoomVideoSDKUser*>*) override {}
// ... and many more for live stream, subsession, broadcast, etc.
```

See `zoom_video_sdk_delegate_interface.h` for complete list (~90 methods).

### IZoomVideoSDKRawDataPipeDelegate Requirements

**VERSION SENSITIVITY**: Interface methods may be added/removed between SDK versions.

```cpp
// Minimal raw data pipe delegate listing the callbacks to override
class VideoDelegate : public IZoomVideoSDKRawDataPipeDelegate {
public:
    virtual void onRawDataFrameReceived(YUVRawDataI420* data) override { /* handle frame */ }
    virtual void onRawDataStatusChanged(RawDataStatus status) override { /* handle status */ }
    virtual void onShareCursorDataReceived(ZoomVideoSDKShareCursorData info) override {} // REQUIRED in 2.4.12
};
```

## Raw Data Capture

### Video Raw Data (YUV I420)

```cpp
// Receives YUV I420 frames from a subscribed video pipe
class VideoEncoder : public IZoomVideoSDKRawDataPipeDelegate {
public:
    virtual void onRawDataFrameReceived(YUVRawDataI420* data) override {
        if (!data) {
            return;
        }

        int width = data->GetStreamWidth();
        int height = data->GetStreamHeight();

        char* yBuffer = data->GetYBuffer();
        char* uBuffer = data->GetUBuffer();
        char* vBuffer = data->GetVBuffer();
        char* alphaBuffer = data->GetAlphaBuffer(); // Optional

        unsigned long long timestamp = data->GetTimeStamp();
        int rotation = data->GetRotation(); // 0, 90, 180, 270
        bool isLimited = data->IsLimitedI420();

        // Reference counting for async processing
        if (data->CanAddRef()) {
            data->AddRef();
            // Hand the frame to a background thread. In real async code, move this
            // Release() into that thread and call it only after processing is finished.
            data->Release();
        }
    }

    virtual void onRawDataStatusChanged(RawDataStatus status) override {
        // RawData_On or RawData_Off
    }

    // REQUIRED in 2.4.12 - without this override the class cannot be instantiated
    virtual void onShareCursorDataReceived(ZoomVideoSDKShareCursorData info) override {}
};

// Subscribe to a user's video at 720p.
// The VideoEncoder pointer is not stored here; keep it if you need to unsubscribe or delete it later.
user->GetVideoPipe()->subscribe(ZoomVideoSDKResolution_720P, new VideoEncoder());
```

### Audio Raw Data (PCM)

```cpp
// Subscribe to audio in onSessionJoin or onUserAudioStatusChanged.
// Check audioHelper for null before using it in production code.
IZoomVideoSDKAudioHelper* audioHelper = video_sdk_obj->getAudioHelper();
audioHelper->subscribe();

// Delegate callback that delivers the mixed audio stream:
virtual void onMixedAudioRawDataReceived(AudioRawData* data_) override {
    // Sample data (PCM 16-bit) and its length
    char* const pcm = data_->GetBuffer();
    const unsigned int pcmLen = data_->GetBufferLen();

    // Stream format and timing
    const unsigned int rate = data_->GetSampleRate();
    const unsigned int channelCount = data_->GetChannelNum();
    const unsigned long long capturedAt = data_->GetTimeStamp();
}

// Convert PCM to MP3 (match -ar and -ac to GetSampleRate() and GetChannelNum()):
// ffmpeg -f s16le -ar 32000 -ac 1 -i output.pcm output.mp3
```

## Raw Data Injection

### Virtual Audio Mic

```cpp
// Virtual microphone that forwards caller-supplied audio to the session.
// NOTE: SDK callbacks run on SDK threads; synchronize access to the members
// if SendAudio() is called from another thread.
class MyAudioMic : public IZoomVideoSDKVirtualAudioMic {
public:
    // Stores the sender provided by the SDK
    virtual void onMicInitialize(IZoomVideoSDKAudioSender* sender) override {
        audio_sender_ = sender;
    }

    // Start sending audio frames from here on
    virtual void onMicStartSend() override { can_send_ = true; }

    virtual void onMicStopSend() override { can_send_ = false; }

    virtual void onMicUninitialized() override {
        can_send_ = false;
        audio_sender_ = nullptr;
    }

    // Sends one audio buffer; ignored when the buffer is empty or the SDK has
    // not asked for audio (outside onMicStartSend/onMicStopSend)
    void SendAudio(char* data, unsigned int len, int sampleRate) {
        if (!can_send_ || !audio_sender_ || !data || len == 0) {
            return;
        }
        audio_sender_->Send(data, len, sampleRate);
    }

private:
    IZoomVideoSDKAudioSender* audio_sender_ = nullptr;
    bool can_send_ = false;
};

// Set before calling joinSession().
// Keep your own pointer to the mic if you need to call SendAudio() later.
session_context.virtualAudioMic = new MyAudioMic();
// Connect audio and join unmuted
session_context.audioOption.connect = true;
session_context.audioOption.mute = false;
```

### Virtual Video Source

```cpp
class MyVideoSource : public IZoomVideoSDKVideoSource {
public:
    virtual void onInitialize(IZoomVideoSDKVideoSender* sender,
                             IVideoSDKVector<VideoSourceCapability>* caps,
                             VideoSourceCapability& suggest) override {
        video_sender_ = sender;
    }
    
    virtual void onStartSend() override {
        // Start sending video frames
    }
    
    virtual void onStopSend() override {}
    virtual void onPropertyChange(...) override {}
    
    void SendFrame(char* y, char* u, char* v, int w, int h, int rotation) {
        if (video_sender_) {
            video_sender_->sendVideoFrame(y, u, v, w, h, 0, rotation);
        }
    }
    
private:
    IZoomVideoSDKVideoSender* video_sender_ = nullptr;
};

// Set before calling joinSession().
// Keep your own pointer to the source if you need to call SendFrame() later.
session_context.externalVideoSource = new MyVideoSource();
```

## Helper Interfaces

### Audio Helper
```cpp
IZoomVideoSDKAudioHelper* audio = video_sdk_obj->getAudioHelper();
audio->startAudio();
audio->stopAudio();
audio->muteAudio(true);
audio->subscribe();    // For raw data callbacks
audio->unSubscribe();
```

### Video Helper
```cpp
IZoomVideoSDKVideoHelper* video = video_sdk_obj->getVideoHelper();
video->startVideo();
video->stopVideo();
video->rotateMyVideo(90);
IVideoSDKVector<IZoomVideoSDKCameraDevice*>* cameras = video->getCameraList();
```

### Share Helper
```cpp
// Overview of share helper calls (not a sequence to run as-is)
IZoomVideoSDKShareHelper* share = video_sdk_obj->getShareHelper();
share->startShare();
// shareSource is your own share source object, defined outside this snippet
share->startSharingExternalSource(shareSource);
share->stopShare();
bool isSharing = share->isSharingOut();
```

### Chat Helper
```cpp
IZoomVideoSDKChatHelper* chat = video_sdk_obj->getChatHelper();
// Message everyone in the session
chat->sendChatToAll("Hello!");
// Message a single user
chat->sendChatToUser(user, "Private message");
```

### Recording Helper
```cpp
IZoomVideoSDKRecordingHelper* rec = video_sdk_obj->getRecordingHelper();
// Start cloud recording only when the pre-check reports success
if (rec->canStartRecording() == ZoomVideoSDKErrors_Success) {
    rec->startCloudRecording();
}
```

### Live Stream Helper
```cpp
IZoomVideoSDKLiveStreamHelper* ls = video_sdk_obj->getLiveStreamHelper();
// Start streaming only when the pre-check reports success
if (ls->canStartLiveStream() == ZoomVideoSDKErrors_Success) {
    // Arguments: RTMP URL, stream key, broadcast URL
    ls->startLiveStream("rtmp://...", "stream-key", "broadcast-url");
}
```

### Live Transcription Helper

**Note**: The session host can start/stop live transcription via the SDK object. Participants receive transcription messages via callbacks.

```cpp
IZoomVideoSDKLiveTranscriptionHelper* ltt = video_sdk_obj->getLiveTranscriptionHelper();

// Start transcription only if allowed (host privilege required)
if (ltt->canStartLiveTranscription()) {
    ltt->startLiveTranscription();
}

// Set the spoken language (optional) - this example picks the first available one
IVideoSDKVector<ILiveTranscriptionLanguage*>* languages = ltt->getAvailableSpokenLanguages();
if (languages && languages->GetCount() > 0) {
    ltt->setSpokenLanguage(languages->GetItem(0)->getLTTLanguageID());
}

// Receive transcription in the delegate callback and print "[speaker]: text":
virtual void onLiveTranscriptionMsgInfoReceived(ILiveTranscriptionMessageInfo* info) override {
    if (!info) {
        return;
    }
    const char* speaker = info->getSpeakerName();
    const char* content = info->getMessageContent();
    // Passing a null pointer to %s is undefined behavior, so fall back to empty strings
    printf("[%s]: %s\n", speaker ? speaker : "", content ? content : "");
}

// Monitor transcription status changes in the delegate callback:
virtual void onLiveTranscriptionStatus(ZoomVideoSDKLiveTranscriptionStatus status) override {
    // status is ZoomVideoSDKLiveTranscription_Status_Start or _Stop
}
```

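## CMakeLists.txt Template (SDK Under `src/`)

Use this variant when the SDK headers and libraries live in `src/include` and `src/lib` instead of the top-level `include/` and `lib/` directories.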

```cmake
# Builds the bot into bin/ against the SDK in src/include and src/lib
cmake_minimum_required(VERSION 3.10)
project(ZoomVideoSDKBot)

set(CMAKE_CXX_STANDARD 14)
set(CMAKE_CXX_STANDARD_REQUIRED ON)

find_package(PkgConfig REQUIRED)
pkg_check_modules(GLIB REQUIRED glib-2.0)

include_directories(
    ${CMAKE_SOURCE_DIR}/src/include
    ${CMAKE_SOURCE_DIR}/src/include/zoom_video_sdk  # For helpers/ relative includes
    ${GLIB_INCLUDE_DIRS}
)

# Must come before add_executable() to apply to the target
link_directories(${CMAKE_SOURCE_DIR}/src/lib/zoom_video_sdk)

add_executable(${PROJECT_NAME}
    src/main.cpp
    src/ZoomVideoSDKRawDataPipeDelegate.cpp
    src/ZoomVideoSDKVirtualAudioMic.cpp
    src/ZoomVideoSDKVirtualAudioSpeaker.cpp
)

target_link_libraries(${PROJECT_NAME}
    videosdk
    ${GLIB_LIBRARIES}
    pthread
    z
    lzma
)

# Place the binary in bin/, where the run instructions expect it
set_target_properties(${PROJECT_NAME} PROPERTIES
    RUNTIME_OUTPUT_DIRECTORY ${CMAKE_SOURCE_DIR}/bin
)
```

## Build & Run

```bash
cmake -B build
cd build && make

# Run from bin directory
cd bin
export LD_LIBRARY_PATH=$LD_LIBRARY_PATH:../src/lib/zoom_video_sdk
./ZoomVideoSDKBot
```

## Headless Linux (Docker/WSL)

```bash
# Install and start PulseAudio
sudo apt install -y pulseaudio
pulseaudio --start

# Create virtual output (sink) and input (source) devices
pactl load-module module-null-sink sink_name=virtual_speaker
pactl load-module module-null-source source_name=virtual_mic

# Write the Zoom config (overwrites any existing ~/.config/zoomus.conf)
mkdir -p ~/.config
cat > ~/.config/zoomus.conf << EOF
[General]
system.audio.type=default
EOF
```

Alternatively, implement the `IZoomVideoSDKVirtualAudioSpeaker` and `IZoomVideoSDKVirtualAudioMic` interfaces instead of using PulseAudio.

## Thread Safety

- SDK callbacks are on SDK's internal threads
- Don't perform heavy operations in callbacks
- Use message queues for async processing
- Don't call `cleanup()` inside callbacks

```cpp
// Reference counting for async use
if (data->CanAddRef()) {
    data->AddRef();
    // Queue the data for processing on a worker thread
    data->Release(); // In real code, call this from the worker once processing is done
}
```

## Custom UI Frameworks

For applications requiring a graphical user interface, use these quickstart templates:

### Qt Framework (Recommended)

**Repository**: https://github.com/tanchunsiong/videosdk-linux-qt-quickstart

```bash
# Prerequisites
sudo apt install -y qt6-base-dev qt6-tools-dev libasound2-dev cmake git

# Get the source
git clone https://github.com/tanchunsiong/videosdk-linux-qt-quickstart.git

# Build (-p keeps this step re-runnable)
cd videosdk-linux-qt-quickstart/src
mkdir -p build && cd build
export Qt6_DIR=/usr/lib/x86_64-linux-gnu/cmake/Qt6  # x86_64 path; adjust for other architectures
cmake .. && make -j"$(nproc)"

# Run
./run_qt_demo.sh
```

**Features**:
- Qt6/Qt5 cross-platform GUI
- Video rendering with QPainter + QImage
- YUV-to-RGB conversion (ITU-R BT.601)
- ALSA audio playback
- Device selection (camera, mic, speaker)
- Session management UI

**Key Components**:
- `QtMainWindow` - Main window with controls
- `QtVideoWidget` - Video display widget
- `QtVideoRenderer` - Video rendering logic
- `QtPreviewVideoHandler` - Self video preview
- `QtRemoteVideoHandler` - Remote video streams

**Qt Platform Options**:
```bash
# Desktop
./run_qt_demo.sh

# Headless/Server
QT_QPA_PLATFORM=offscreen ./run_qt_demo.sh

# Wayland
QT_QPA_PLATFORM=wayland ./run_qt_demo.sh

# X11 with SSH forwarding
ssh -X user@host
export DISPLAY=:10.0
./run_qt_demo.sh
```

### GTK Framework

**Repository**: https://github.com/tanchunsiong/videosdk-linux-gtk-quickstart

```bash
# Prerequisites
sudo apt install -y libgtkmm-3.0-dev libsdl2-dev libasound2-dev libcurl4-openssl-dev cmake git

# Get the source
git clone https://github.com/tanchunsiong/videosdk-linux-gtk-quickstart.git

# Build (-p keeps this step re-runnable)
cd videosdk-linux-gtk-quickstart/src
mkdir -p build && cd build
cmake .. && make

# Run
cd ../bin && ./SkeletonDemo
```

**Features**:
- GTKmm 3.0 native Linux GUI
- SDL2 + Cairo video rendering
- ALSA audio integration
- Device hot-swapping
- Separate self/remote video panels
- Chat system

**Key Components**:
- `VideoRenderer` - SDL2-based rendering engine
- `VideoDisplayBridge` - SDK to renderer connection
- `PreviewVideoHandler` - Camera preview
- `RemoteVideoRawDataHandler` - Remote participant video

**Architecture**:
```text
┌─────────────────────────────────────────────────────────┐
│                  GTK User Interface                      │
├─────────────────────────────────────────────────────────┤
│  Session Controls │ Device Selection │ Video Controls   │
├─────────────────────────────────────────────────────────┤
│   Self Video      │   Status Area    │  Remote Video    │
│  (Left Panel)     │                  │  (Right Panel)   │
└─────────────────────────────────────────────────────────┘
                            │
                            ▼
┌─────────────────────────────────────────────────────────┐
│                 Video Processing Layer                   │
│  VideoRenderer ←→ VideoDisplayBridge ←→ Device Manager  │
└─────────────────────────────────────────────────────────┘
                            │
                            ▼
┌─────────────────────────────────────────────────────────┐
│                    Zoom Video SDK                        │
└─────────────────────────────────────────────────────────┘
```

### Comparison

| Feature | Qt | GTK |
|---------|----|----|
| Cross-platform | Yes (Windows, Mac, Linux) | Linux-focused |
| Video Rendering | QPainter + QImage | SDL2 + Cairo |
| Threading | Qt signals/slots | GLib main loop |
| Modern C++ | Better support | Good support |
| Performance | Slightly better | Good |
| Learning Curve | Moderate | Moderate |

- **Choose Qt** for cross-platform apps, modern C++ features, and better tooling.
- **Choose GTK** for a native Linux look, a lightweight footprint, and GNOME integration.

## Runtime Setup

### Required Symlinks

```bash
cd lib/zoom_video_sdk

# Versioned name for the main SDK library
ln -sf libvideosdk.so libvideosdk.so.1

# Unversioned names for each bundled Qt5 module (if using bundled Qt)
for module in Core Gui Network Qml Quick; do
    ln -sf "libQt5${module}.so.5" "libQt5${module}.so"
done
```

### Output Directories

Create the raw data capture directories next to the binary (run this from the project root):

```bash
# One directory each for audio and video captures
mkdir -p bin/output/{audio,video}
```

### Raw File Playback

```bash
# Audio (PCM 16-bit, 32kHz, Mono)
ffplay -f s16le -ar 32000 -ac 1 output/audio/mixed_audio.pcm

# Video (YUV420P) - adjust resolution as needed
ffplay -f rawvideo -pixel_format yuv420p -video_size 640x360 output/video/video.yuv

# Convert audio to MP3
ffmpeg -f s16le -ar 32000 -ac 1 -i audio.pcm output.mp3

# Convert video to MP4
ffmpeg -f rawvideo -pixel_format yuv420p -video_size 640x360 -framerate 30 -i video.yuv -c:v libx264 output.mp4
```

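## Error Codes

**VERSION SENSITIVITY**: Verify these names and numeric values against the `ZoomVideoSDKErrors` enum in your SDK headers.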

| Code | Name | Description |
|------|------|-------------|
| 0 | Success | Operation succeeded |
| 1001 | Auth_Error | Authentication failed |
| 1002 | Auth_Empty_Token | No token provided |
| 1003 | Auth_Wrong_Token | Invalid token |
| 1004 | Auth_Expired_Token | Token expired |
| 3001 | Session_Join_Failed | Failed to join |
| 3008 | Session_Need_Password | Password required |
| 3009 | Session_Password_Wrong | Wrong password |

## Reference Files

See `linux-reference.md` for the complete API documentation.
