# Zoom Video SDK Linux - API Reference

**Source**: https://marketplacefront.zoom.us/sdk/custom/linux/

## Complete Class List

### Core SDK

| Class | Description |
|-------|-------------|
| `IZoomVideoSDK` | Main singleton object - session creation, callbacks, features |
| `IZoomVideoSDKSession` | Session information interface |
| `IZoomVideoSDKDelegate` | Event callbacks for session events |
| `IZoomVideoSDKUser` | User object interface |
| `IZoomVideoSDKUserHelper` | User management helper |

### Raw Data Interfaces

| Class | Description |
|-------|-------------|
| `AudioRawData` | Audio raw data handler (PCM) |
| `YUVRawDataI420` | YUV raw data handler (I420 format) |
| `YUVProcessDataI420` | YUV processing data |
| `IZoomVideoSDKRawDataPipe` | Video/share raw data pipe |
| `IZoomVideoSDKRawDataPipeDelegate` | Video/share raw data sink |
| `IYUVRawDataI420Converter` | I420 YUV converter |

### Virtual Devices

| Class | Description |
|-------|-------------|
| `IZoomVideoSDKVirtualAudioMic` | Virtual audio microphone for injection |
| `IZoomVideoSDKVirtualAudioSpeaker` | Virtual audio speaker for headless environments |
| `IZoomVideoSDKVideoSource` | Video source for injection |
| `IZoomVideoSDKVideoSourcePreProcessor` | Video preprocessing |
| `IZoomVideoSDKShareSource` | Share source for injection |
| `IZoomVideoSDKSharePreprocessor` | Share preprocessing |

### Senders

| Class | Description |
|-------|-------------|
| `IZoomVideoSDKAudioSender` | Audio raw data sender |
| `IZoomVideoSDKVideoSender` | Video raw data sender |
| `IZoomVideoSDKShareSender` | Share raw data sender |
| `IZoomVideoSDKShareAudioSender` | Share audio sender |
| `IZoomVideoSDKShareAudioSource` | Share audio source |

### Helpers

| Class | Description |
|-------|-------------|
| `IZoomVideoSDKAudioHelper` | Audio controls |
| `IZoomVideoSDKVideoHelper` | Video/camera controls |
| `IZoomVideoSDKShareHelper` | Screen sharing |
| `IZoomVideoSDKChatHelper` | Chat messaging |
| `IZoomVideoSDKRecordingHelper` | Cloud recording |
| `IZoomVideoSDKLiveStreamHelper` | RTMP live streaming |
| `IZoomVideoSDKLiveTranscriptionHelper` | Live transcription |
| `IZoomVideoSDKPhoneHelper` | Phone dial-out |
| `IZoomVideoSDKCmdChannel` | Command channel |
| `IZoomVideoSDKCRCHelper` | Conference Room Connector (CRC) calls to H.323/SIP devices |
| `IZoomVideoSDKWhiteboardHelper` | Whiteboard |
| `IZoomVideoSDKAnnotationHelper` | Annotations |
| `IZoomVideoSDKNetworkConnectionHelper` | Network connection |
| `IZoomVideoSDKSubSessionHelper` | Subsession helper |
| `IZoomVideoSDKSubSessionManager` | Subsession manager |

### Settings Helpers

| Class | Description |
|-------|-------------|
| `IZoomVideoSDKAudioSettingHelper` | Audio settings |
| `IZoomVideoSDKVideoSettingHelper` | Video settings |
| `IZoomVideoSDKShareSettingHelper` | Share settings |
| `IZoomVideoSDKTestAudioDeviceHelper` | Audio device testing |

### Devices

| Class | Description |
|-------|-------------|
| `IZoomVideoSDKCameraDevice` | Camera device |
| `IZoomVideoSDKMicDevice` | Microphone device |
| `IZoomVideoSDKSpeakerDevice` | Speaker device |
| `IVirtualBackgroundItem` | Virtual background item |

### Streaming

| Class | Description |
|-------|-------------|
| `IZoomVideoSDKIncomingLiveStreamHelper` | Incoming live stream |
| `IZoomVideoSDKBroadcastStreamingController` | Broadcast controller |
| `IZoomVideoSDKBroadcastStreamingViewer` | Broadcast viewer |
| `IZoomVideoSDKBroadcastStreamingAudioCallback` | Broadcast audio callback |
| `IZoomVideoSDKBroadcastStreamingVideoCallback` | Broadcast video callback |

### Session & Messages

| Class | Description |
|-------|-------------|
| `IZoomVideoSDKChatMessage` | Chat message |
| `ILiveTranscriptionLanguage` | Transcription language |
| `ILiveTranscriptionMessageInfo` | Transcription message |
| `IZoomVideoSDKSessionDialInNumberInfo` | Dial-in info |
| `IZoomVideoSDKPhoneSupportCountryInfo` | Phone country info |

### Subsessions

| Class | Description |
|-------|-------------|
| `ISubSessionKit` | Subsession kit |
| `ISubSessionUser` | Subsession user |
| `ISubSessionUserHelpRequestHandler` | Help request handler |
| `IZoomVideoSDKSubSessionParticipant` | Subsession participant |

### File Transfer

| Class | Description |
|-------|-------------|
| `IZoomVideoSDKFileTransferBaseInfo` | File transfer base info |
| `IZoomVideoSDKSendFile` | Outgoing file transfer |
| `IZoomVideoSDKReceiveFile` | Incoming file transfer |

### Handlers

| Class | Description |
|-------|-------------|
| `IZoomVideoSDKPasswordHandler` | Password handler |
| `IZoomVideoSDKRecordingConsentHandler` | Recording consent |
| `IZoomVideoSDKCameraControlRequestHandler` | Camera control requests |
| `IZoomVideoSDKRemoteCameraControlHelper` | Remote camera control |
| `IZoomVideoSDKProxySettingHandler` | Proxy settings |
| `IZoomVideoSDKSSLCertificateInfo` | SSL certificate info |

### Canvas & Actions

| Class | Description |
|-------|-------------|
| `IZoomVideoSDKCanvas` | Video/share canvas |
| `IZoomVideoSDKShareAction` | Share action |
| `IMonitorListBuilder` | Monitor list builder |

### Utilities

| Class | Description |
|-------|-------------|
| `IVideoSDKVector` | Templated list used to pass collections (users, capabilities) to callbacks |
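
Callbacks hand over lists as `IVideoSDKVector<T>*`, so a small conversion helper is often handy. This is a minimal sketch: the accessor names `GetCount()` and `GetItem()` are assumptions (this reference does not list the template's members), the class below is a stand-in, and `toStdVector` is a hypothetical helper.

```cpp
#include <cassert>
#include <cstddef>
#include <vector>

// Stand-in for the SDK template; GetCount()/GetItem() are assumed names.
template <class T>
class IVideoSDKVector {
public:
    virtual ~IVideoSDKVector() = default;
    virtual int GetCount() = 0;
    virtual T GetItem(int index) = 0;
};

// Hypothetical helper: copies the items into a std::vector.
// A null list yields an empty result.
template <class T>
std::vector<T> toStdVector(IVideoSDKVector<T>* list) {
    std::vector<T> out;
    if (!list) return out;
    const int count = list->GetCount();
    assert(count >= 0);
    out.reserve(static_cast<std::size_t>(count));
    for (int i = 0; i < count; ++i) out.push_back(list->GetItem(i));
    return out;
}
```

For `T = IZoomVideoSDKUser*` this copies only the pointers, not the user objects they point to.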

---

## Structures

### Initialization

```cpp
struct ZoomVideoSDKExtendParams {
    const zchar_t* speakerTestFilePath;
    // Additional extended parameters
};

struct ZoomVideoSDKInitParams {
    const zchar_t* domain;               // Required: "https://zoom.us"
    bool enableLog;                      // Enable logging
    const zchar_t* logFilePrefix;        // Log file prefix
    ZoomVideoSDKRawDataMemoryMode videoRawDataMemoryMode; // Stack or heap
    ZoomVideoSDKRawDataMemoryMode shareRawDataMemoryMode; // Stack or heap
    ZoomVideoSDKRawDataMemoryMode audioRawDataMemoryMode; // Stack or heap
    bool enableIndirectRawdata;          // Indirect raw data access
    ZoomVideoSDKExtendParams* extendParams; // Extended parameters
};
```
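
A minimal sketch of filling these parameters for a raw-data client. The types are stand-ins copied from this reference so the snippet compiles without the SDK headers, `zchar_t` is assumed to be `char` on Linux, and `makeInitParams` is a hypothetical helper. Heap mode for all three streams matches the Linux session join example.

```cpp
#include <cassert>

using zchar_t = char;  // Assumption: narrow characters on Linux

// Stand-ins for the SDK declarations.
enum ZoomVideoSDKRawDataMemoryMode {
    ZoomVideoSDKRawDataMemoryModeStack,
    ZoomVideoSDKRawDataMemoryModeHeap
};
struct ZoomVideoSDKExtendParams;
struct ZoomVideoSDKInitParams {
    const zchar_t* domain;
    bool enableLog;
    const zchar_t* logFilePrefix;
    ZoomVideoSDKRawDataMemoryMode videoRawDataMemoryMode;
    ZoomVideoSDKRawDataMemoryMode shareRawDataMemoryMode;
    ZoomVideoSDKRawDataMemoryMode audioRawDataMemoryMode;
    bool enableIndirectRawdata;
    ZoomVideoSDKExtendParams* extendParams;
};

// Hypothetical helper. Only the pointer to logPrefix is stored,
// so the caller must keep that string alive.
ZoomVideoSDKInitParams makeInitParams(const zchar_t* logPrefix) {
    assert(logPrefix != nullptr);
    ZoomVideoSDKInitParams params{};  // Zero every field first
    params.domain = "https://zoom.us";
    params.enableLog = true;
    params.logFilePrefix = logPrefix;
    // Heap mode for every raw data stream.
    params.videoRawDataMemoryMode = ZoomVideoSDKRawDataMemoryModeHeap;
    params.shareRawDataMemoryMode = ZoomVideoSDKRawDataMemoryModeHeap;
    params.audioRawDataMemoryMode = ZoomVideoSDKRawDataMemoryModeHeap;
    return params;
}
```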

### Session Context

```cpp
struct ZoomVideoSDKVideoOption {
    bool localVideoOn;                   // Start with video on
};

struct ZoomVideoSDKAudioOption {
    bool connect;                        // Connect to audio
    bool mute;                           // Start muted
};

struct ZoomVideoSDKSessionContext {
    const zchar_t* sessionName;          // Required
    const zchar_t* sessionPassword;      // Optional
    const zchar_t* userName;             // Required
    const zchar_t* token;                // Required: JWT
    unsigned int sessionIdleTimeoutMins; // 0 = never time out, default 40
    bool autoLoadMutliStream;            // Auto-load multiple streams

    ZoomVideoSDKVideoOption videoOption;
    ZoomVideoSDKAudioOption audioOption;

    // Virtual devices and preprocessing
    IZoomVideoSDKVideoSource* externalVideoSource;
    IZoomVideoSDKVirtualAudioMic* virtualAudioMic;
    IZoomVideoSDKVirtualAudioSpeaker* virtualAudioSpeaker;
    IZoomVideoSDKVideoSourcePreProcessor* preProcessor;
};
```
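
The context holds raw string pointers, so something else has to own the text. One possible sketch for a headless, listen-only participant follows. The structs are trimmed stand-ins, `zchar_t` is assumed to be `char`, an absent password is passed as an empty string, and `ListenerConfig` is a hypothetical type.

```cpp
#include <cassert>
#include <string>

using zchar_t = char;  // Assumption: narrow characters on Linux

// Trimmed stand-ins for the SDK declarations.
class IZoomVideoSDKVirtualAudioSpeaker;
struct ZoomVideoSDKVideoOption { bool localVideoOn; };
struct ZoomVideoSDKAudioOption { bool connect; bool mute; };
struct ZoomVideoSDKSessionContext {
    const zchar_t* sessionName;
    const zchar_t* sessionPassword;
    const zchar_t* userName;
    const zchar_t* token;
    unsigned int sessionIdleTimeoutMins;
    ZoomVideoSDKVideoOption videoOption;
    ZoomVideoSDKAudioOption audioOption;
    IZoomVideoSDKVirtualAudioSpeaker* virtualAudioSpeaker;
};

// Hypothetical owner of the strings the context points into.
struct ListenerConfig {
    std::string sessionName, password, userName, jwt;

    ZoomVideoSDKSessionContext toContext(IZoomVideoSDKVirtualAudioSpeaker* speaker) const {
        // The three required fields must be present.
        assert(!sessionName.empty() && !userName.empty() && !jwt.empty());
        ZoomVideoSDKSessionContext ctx{};
        ctx.sessionName = sessionName.c_str();
        // Empty string when there is no password.
        ctx.sessionPassword = password.c_str();
        ctx.userName = userName.c_str();
        ctx.token = jwt.c_str();
        ctx.sessionIdleTimeoutMins = 40;       // 0 would mean never time out
        ctx.videoOption.localVideoOn = false;  // No camera
        ctx.audioOption.connect = true;        // Receive audio
        ctx.audioOption.mute = true;           // Send nothing
        ctx.virtualAudioSpeaker = speaker;
        return ctx;
    }
};
```

The `ListenerConfig` object must outlive every use of the returned context, since the context only borrows its strings.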

### Statistics

```cpp
struct ZoomVideoSDKSessionAudioStatisticInfo {
    int frequency;
    int latency;
    int Jitter;
    float packetLossAvg;
    float packetLossMax;
};

// Session-level video and share statistics
struct ZoomVideoSDKSessionASVStatisticInfo {
    int frame_width;
    int frame_height;
    int fps;
    int latency;
    int Jitter;
    float packetLossAvg;
    float packetLossMax;
};

// Aliases
typedef ZoomVideoSDKSessionASVStatisticInfo _SessionASVStatisticInfo;
typedef ZoomVideoSDKSessionAudioStatisticInfo _SessionAudioStatisticInfo;

struct ZoomVideoSDKVideoStatisticInfo {
    int width;
    int height;
    int fps;
    int bps;
};

struct ZoomVideoSDKShareStatisticInfo {
    int width;
    int height;
    int fps;
    int bps;
};
```

### Video/Audio Status

```cpp
struct ZoomVideoSDKVideoStatus {
    bool isOn;
    bool hasSource;
};

struct ZoomVideoSDKAudioStatus {
    bool isMuted;
    bool isAudioConnected;
    ZoomVideoSDKAudioType audioType;
};

struct VideoSourceCapability {
    unsigned int width;
    unsigned int height;
    unsigned int frame;  // FPS
};
```

### Live Streaming

```cpp
struct ZoomVideoSDKLiveStreamParams {
    const zchar_t* streamUrl;           // RTMP URL
    const zchar_t* streamKey;           // Stream key
    const zchar_t* broadcastUrl;        // Broadcast URL
};

struct ZoomVideoSDKLiveStreamSetting {
    // Live stream settings
};

struct IncomingLiveStreamStatus {
    // Incoming stream status
};
```

### Share

```cpp
struct ZoomVideoSDKShareOption {
    bool isWithDeviceAudio;
    bool isOptimizeForSharedVideo;
};

struct ZoomVideoSDKShareCursorData {
    int x;
    int y;
    // Cursor information
};

struct ZoomVideoSDKSharePreprocessParam {
    // Preprocessing parameters
};
```

### File Transfer

```cpp
struct FileTransferProgress {
    unsigned long long transferredSize;
    unsigned long long totalSize;
    float percentage;
};

struct ZoomVideoSDKFileStatus {
    // File transfer status
};
```

### Misc

```cpp
struct ZoomVideoSDKViewSize {
    int width;
    int height;
};

struct tagVideoPreferenceSetting {
    // Video preference settings
};

struct tagProxySettings {
    // Proxy configuration
};

struct InvitePhoneUserInfo {
    const zchar_t* countryCode;
    const zchar_t* phoneNumber;
    const zchar_t* displayName;
};

struct ZoomVideoSDKSteamingJoinContext {
    // Streaming join context
};
```

---

## IZoomVideoSDK (Main Interface)

```cpp
class IZoomVideoSDK {
public:
    // Lifecycle
    virtual ZoomVideoSDKErrors initialize(ZoomVideoSDKInitParams& params) = 0;
    virtual ZoomVideoSDKErrors cleanup() = 0;
    
    // Session management
    virtual IZoomVideoSDKSession* joinSession(ZoomVideoSDKSessionContext& params) = 0;
    virtual ZoomVideoSDKErrors leaveSession(bool end) = 0; // end = true ends the session for everyone (host)
    virtual IZoomVideoSDKSession* getSessionInfo() = 0;
    virtual bool isInSession() = 0;
    
    // Listeners
    virtual void addListener(IZoomVideoSDKDelegate* listener) = 0;
    virtual void removeListener(IZoomVideoSDKDelegate* listener) = 0;
    
    // Helpers
    virtual IZoomVideoSDKAudioHelper* getAudioHelper() = 0;
    virtual IZoomVideoSDKVideoHelper* getVideoHelper() = 0;
    virtual IZoomVideoSDKUserHelper* getUserHelper() = 0;
    virtual IZoomVideoSDKShareHelper* getShareHelper() = 0;
    virtual IZoomVideoSDKRecordingHelper* getRecordingHelper() = 0;
    virtual IZoomVideoSDKLiveStreamHelper* getLiveStreamHelper() = 0;
    virtual IZoomVideoSDKChatHelper* getChatHelper() = 0;
    virtual IZoomVideoSDKCmdChannel* getCmdChannel() = 0;
    virtual IZoomVideoSDKPhoneHelper* getPhoneHelper() = 0;
    virtual IZoomVideoSDKLiveTranscriptionHelper* getLiveTranscriptionHelper() = 0;
    virtual IZoomVideoSDKCRCHelper* getCRCHelper() = 0;
    virtual IZoomVideoSDKWhiteboardHelper* getWhiteboardHelper() = 0;
    virtual IZoomVideoSDKSubSessionHelper* getSubSessionHelper() = 0;
    virtual IZoomVideoSDKIncomingLiveStreamHelper* getIncomingLiveStreamHelper() = 0;
    
    // Settings
    virtual IZoomVideoSDKAudioSettingHelper* getAudioSettingHelper() = 0;
    virtual IZoomVideoSDKVideoSettingHelper* getVideoSettingHelper() = 0;
    virtual IZoomVideoSDKShareSettingHelper* getShareSettingHelper() = 0;
    virtual IZoomVideoSDKTestAudioDeviceHelper* GetAudioDeviceTestHelper() = 0;
    virtual IZoomVideoSDKNetworkConnectionHelper* getNetworkConnectionHelper() = 0;
    
    // Utilities
    virtual const zchar_t* getSDKVersion() = 0;
    virtual const zchar_t* exportLog() = 0;
    virtual ZoomVideoSDKErrors cleanAllExportedLogs() = 0;
};
```
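
The lifecycle, session, and listener calls come in pairs, which suits an RAII wrapper. A minimal sketch, assuming the order initialize, add listener, join, and the reverse on teardown, and assuming `leaveSession(false)` leaves without ending the session. The interface is a trimmed stand-in and `SdkSession` is a hypothetical class.

```cpp
#include <cassert>

// Trimmed stand-ins for the SDK declarations.
enum ZoomVideoSDKErrors { ZoomVideoSDKErrors_Success = 0, ZoomVideoSDKErrors_Internal_Error = 2 };
struct ZoomVideoSDKInitParams {};
struct ZoomVideoSDKSessionContext {};
class IZoomVideoSDKSession {};
class IZoomVideoSDKDelegate {};
class IZoomVideoSDK {
public:
    virtual ~IZoomVideoSDK() = default;
    virtual ZoomVideoSDKErrors initialize(ZoomVideoSDKInitParams& params) = 0;
    virtual ZoomVideoSDKErrors cleanup() = 0;
    virtual IZoomVideoSDKSession* joinSession(ZoomVideoSDKSessionContext& params) = 0;
    virtual ZoomVideoSDKErrors leaveSession(bool end) = 0;
    virtual bool isInSession() = 0;
    virtual void addListener(IZoomVideoSDKDelegate* listener) = 0;
    virtual void removeListener(IZoomVideoSDKDelegate* listener) = 0;
};

// Hypothetical wrapper that undoes each successful setup step on destruction.
class SdkSession {
public:
    SdkSession(IZoomVideoSDK& sdk, IZoomVideoSDKDelegate* listener)
        : sdk_(sdk), listener_(listener) { assert(listener_ != nullptr); }
    SdkSession(const SdkSession&) = delete;
    SdkSession& operator=(const SdkSession&) = delete;

    bool start(ZoomVideoSDKInitParams& init, ZoomVideoSDKSessionContext& ctx) {
        if (sdk_.initialize(init) != ZoomVideoSDKErrors_Success) return false;
        initialized_ = true;
        sdk_.addListener(listener_);  // Register first so no join event is missed
        return sdk_.joinSession(ctx) != nullptr;
    }

    ~SdkSession() {
        if (!initialized_) return;
        // Assumption: false leaves without ending the session for others.
        if (sdk_.isInSession()) sdk_.leaveSession(false);
        sdk_.removeListener(listener_);
        sdk_.cleanup();
    }

private:
    IZoomVideoSDK& sdk_;
    IZoomVideoSDKDelegate* listener_;
    bool initialized_ = false;
};
```

If joining and leaving complete asynchronously, production code would likely wait for `onSessionJoin()` before using helpers and for `onSessionLeave()` before calling `cleanup()`.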

---

## IZoomVideoSDKDelegate (Callbacks)

```cpp
class IZoomVideoSDKDelegate {
public:
    // Session
    virtual void onSessionJoin() = 0;
    virtual void onSessionLeave() = 0;
    virtual void onError(ZoomVideoSDKErrors errorCode, int detailErrorCode) = 0;
    virtual void onSessionNeedPassword(IZoomVideoSDKPasswordHandler* handler) = 0;
    virtual void onSessionPasswordWrong(IZoomVideoSDKPasswordHandler* handler) = 0;
    
    // Users
    virtual void onUserJoin(IZoomVideoSDKUserHelper* pUserHelper,
                           IVideoSDKVector<IZoomVideoSDKUser*>* userList) = 0;
    virtual void onUserLeave(IZoomVideoSDKUserHelper* pUserHelper,
                            IVideoSDKVector<IZoomVideoSDKUser*>* userList) = 0;
    virtual void onUserHostChanged(IZoomVideoSDKUserHelper* pUserHelper,
                                  IZoomVideoSDKUser* pUser) = 0;
    virtual void onUserManagerChanged(IZoomVideoSDKUser* pUser) = 0;
    virtual void onUserNameChanged(IZoomVideoSDKUser* pUser) = 0;
    
    // Video
    virtual void onUserVideoStatusChanged(IZoomVideoSDKVideoHelper* pVideoHelper,
                                         IVideoSDKVector<IZoomVideoSDKUser*>* userList) = 0;
    
    // Audio
    virtual void onUserAudioStatusChanged(IZoomVideoSDKAudioHelper* pAudioHelper,
                                         IVideoSDKVector<IZoomVideoSDKUser*>* userList) = 0;
    virtual void onUserActiveAudioChanged(IZoomVideoSDKAudioHelper* pAudioHelper,
                                         IVideoSDKVector<IZoomVideoSDKUser*>* list) = 0;
    
    // Raw Audio
    virtual void onMixedAudioRawDataReceived(AudioRawData* data_) = 0;
    virtual void onOneWayAudioRawDataReceived(AudioRawData* data_,
                                             IZoomVideoSDKUser* pUser) = 0;
    virtual void onSharedAudioRawDataReceived(AudioRawData* data_) = 0;
    
    // Virtual Speaker (same signatures as IZoomVideoSDKVirtualAudioSpeaker)
    virtual void onVirtualSpeakerMixedAudioReceived(AudioRawData* data_) = 0;
    virtual void onVirtualSpeakerOneWayAudioReceived(AudioRawData* data_,
                                                    IZoomVideoSDKUser* pUser) = 0;
    virtual void onVirtualSpeakerSharedAudioReceived(AudioRawData* data_) = 0;
    
    // Share
    virtual void onUserShareStatusChanged(IZoomVideoSDKShareHelper* pShareHelper,
                                         IZoomVideoSDKUser* pUser,
                                         IZoomVideoSDKShareAction* pShareAction) = 0;
    
    // Chat
    virtual void onChatNewMessageNotify(IZoomVideoSDKChatHelper* pChatHelper,
                                       IZoomVideoSDKChatMessage* messageItem) = 0;
    virtual void onChatMsgDeleteNotification(IZoomVideoSDKChatHelper* pChatHelper,
                                            const zchar_t* msgID,
                                            ZoomVideoSDKChatMessageDeleteType deleteBy) = 0;
    virtual void onChatPrivilegeChanged(IZoomVideoSDKChatHelper* pChatHelper,
                                       ZoomVideoSDKChatPrivilegeType privilege) = 0;
    
    // Commands
    virtual void onCommandReceived(IZoomVideoSDKUser* sender, const zchar_t* strCmd) = 0;
    virtual void onCommandChannelConnectResult(bool isSuccess) = 0;
    
    // Recording
    virtual void onCloudRecordingStatus(RecordingStatus status,
                                       IZoomVideoSDKRecordingConsentHandler* pHandler) = 0;
    virtual void onUserRecordingConsent(IZoomVideoSDKUser* pUser) = 0;
    
    // Host Requests
    virtual void onHostAskUnmute() = 0;
    
    // Live Stream
    virtual void onLiveStreamStatusChanged(IZoomVideoSDKLiveStreamHelper* pLiveStreamHelper,
                                          ZoomVideoSDKLiveStreamStatus status) = 0;
    
    // Live Transcription
    virtual void onLiveTranscriptionStatus(ZoomVideoSDKLiveTranscriptionStatus status) = 0;
    virtual void onLiveTranscriptionMsgReceived(const zchar_t* ltMsg,
                                               IZoomVideoSDKUser* pUser,
                                               ZoomVideoSDKLiveTranscriptionOperationType type) = 0;
    virtual void onLiveTranscriptionMsgInfoReceived(ILiveTranscriptionMessageInfo* messageInfo) = 0;
    virtual void onLiveTranscriptionMsgError(ILiveTranscriptionLanguage* spokenLanguage,
                                            ILiveTranscriptionLanguage* transcriptLanguage) = 0;
    virtual void onOriginalLanguageMsgReceived(ILiveTranscriptionMessageInfo* messageInfo) = 0;
    
    // Phone
    virtual void onInviteByPhoneStatus(PhoneStatus status, PhoneFailedReason reason) = 0;
    virtual void onCalloutJoinSuccess(IZoomVideoSDKUser* pUser, const zchar_t* phoneNumber) = 0;
    
    // Camera Control
    virtual void onCameraControlRequestResult(IZoomVideoSDKUser* pUser, bool isApproved) = 0;
    virtual void onCameraControlRequestReceived(IZoomVideoSDKUser* pUser,
                                               ZoomVideoSDKCameraControlRequestType requestType,
                                               IZoomVideoSDKCameraControlRequestHandler* handler) = 0;
    
    // Multi-Camera
    virtual void onMultiCameraStreamStatusChanged(ZoomVideoSDKMultiCameraStreamStatus status,
                                                 IZoomVideoSDKUser* pUser,
                                                 IZoomVideoSDKRawDataPipe* pVideoPipe) = 0;
    
    // Devices
    virtual void onMicSpeakerVolumeChanged(unsigned int micVolume,
                                          unsigned int speakerVolume) = 0;
    virtual void onAudioDeviceStatusChanged(ZoomVideoSDKAudioDeviceType type,
                                           ZoomVideoSDKAudioDeviceStatus status) = 0;
    virtual void onTestMicStatusChanged(ZoomVideoSDK_TESTMIC_STATUS status) = 0;
    virtual void onSelectedAudioDeviceChanged() = 0;
    virtual void onCameraListChanged() = 0;
    
    // Network
    virtual void onUserVideoNetworkStatusChanged(ZoomVideoSDKNetworkStatus status,
                                                IZoomVideoSDKUser* pUser) = 0;
    virtual void onProxyDetectComplete() = 0;
    virtual void onProxySettingNotification(IZoomVideoSDKProxySettingHandler* handler) = 0;
    virtual void onSSLCertVerifiedFailNotification(IZoomVideoSDKSSLCertificateInfo* info) = 0;
    
    // CRC
    virtual void onCallCRCDeviceStatusChanged(ZoomVideoSDKCRCCallStatus status) = 0;
    
    // Canvas
    virtual void onVideoCanvasSubscribeFail(ZoomVideoSDKSubscribeFailReason fail_reason,
                                           IZoomVideoSDKUser* pUser, void* handle) = 0;
    virtual void onShareCanvasSubscribeFail(ZoomVideoSDKSubscribeFailReason fail_reason,
                                           IZoomVideoSDKUser* pUser, void* handle) = 0;
    
    // Annotations
    virtual void onAnnotationHelperCleanUp(IZoomVideoSDKAnnotationHelper* helper) = 0;
    virtual void onAnnotationPrivilegeChange(IZoomVideoSDKUser* pUser, bool enable) = 0;
    virtual void onAnnotationHelperActived(void* handle) = 0;
    
    // Video Alpha Channel
    virtual void onVideoAlphaChannelStatusChanged(bool isAlphaModeOn) = 0;
    
    // File Transfer
    virtual void onSendFileStatus(IZoomVideoSDKSendFile* file,
                                 const FileTransferStatus& status) = 0;
    virtual void onReceiveFileStatus(IZoomVideoSDKReceiveFile* file,
                                    const FileTransferStatus& status) = 0;
};
```
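
Every callback above is pure virtual, so a concrete delegate has to override all of them. One common way to keep that manageable is an adapter base class with empty bodies. This sketch trims the interface to four callbacks; `DelegateAdapter`, `BotDelegate`, and the `"stop"` command are hypothetical, and the atomics assume the state may be read from a different thread than the one delivering callbacks.

```cpp
#include <atomic>
#include <cassert>
#include <cstring>

using zchar_t = char;  // Assumption: narrow characters on Linux

// Trimmed stand-ins for the SDK declarations.
enum ZoomVideoSDKErrors { ZoomVideoSDKErrors_Success = 0, ZoomVideoSDKErrors_Session_Join_Failed = 3001 };
class IZoomVideoSDKUser;
class IZoomVideoSDKDelegate {
public:
    virtual ~IZoomVideoSDKDelegate() = default;
    virtual void onSessionJoin() = 0;
    virtual void onSessionLeave() = 0;
    virtual void onError(ZoomVideoSDKErrors errorCode, int detailErrorCode) = 0;
    virtual void onCommandReceived(IZoomVideoSDKUser* sender, const zchar_t* strCmd) = 0;
};

// Hypothetical adapter: an empty body for every callback.
class DelegateAdapter : public IZoomVideoSDKDelegate {
public:
    void onSessionJoin() override {}
    void onSessionLeave() override {}
    void onError(ZoomVideoSDKErrors, int) override {}
    void onCommandReceived(IZoomVideoSDKUser*, const zchar_t*) override {}
};

// Hypothetical delegate that overrides only what it needs.
class BotDelegate : public DelegateAdapter {
public:
    std::atomic<bool> joined{false};
    std::atomic<bool> stopRequested{false};

    void onSessionJoin() override { joined = true; }
    void onSessionLeave() override { joined = false; }
    void onCommandReceived(IZoomVideoSDKUser*, const zchar_t* strCmd) override {
        assert(strCmd != nullptr);
        if (std::strcmp(strCmd, "stop") == 0) stopRequested = true;  // Example command
    }
};
```

Marking each method `override` turns a signature mismatch with the installed SDK headers into a compile error.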

---

## Raw Data Interfaces

### AudioRawData

```cpp
class AudioRawData {
public:
    virtual char* GetBuffer() = 0;            // PCM 16-bit buffer
    virtual unsigned int GetBufferLen() = 0;  // Buffer length in bytes
    virtual unsigned int GetSampleRate() = 0; // Sample rate (Hz)
    virtual unsigned int GetChannelNum() = 0; // Channels (1=mono, 2=stereo)
    virtual unsigned long long GetTimeStamp() = 0;
};
```
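
Since the buffer is 16-bit PCM and its length is in bytes, duration and level follow from the getters. A minimal sketch, assuming signed, native-endian, interleaved samples; the class is a trimmed stand-in and both functions are hypothetical helpers.

```cpp
#include <algorithm>
#include <cassert>
#include <cstdint>
#include <cstdlib>
#include <cstring>

// Trimmed stand-in for the SDK class.
class AudioRawData {
public:
    virtual ~AudioRawData() = default;
    virtual char* GetBuffer() = 0;
    virtual unsigned int GetBufferLen() = 0;
    virtual unsigned int GetSampleRate() = 0;
    virtual unsigned int GetChannelNum() = 0;
};

// Hypothetical helper: bytes / (2 * channels) samples per channel, divided by the rate.
double durationMs(AudioRawData& data) {
    assert(data.GetSampleRate() > 0 && data.GetChannelNum() > 0);
    const unsigned int perChannel = data.GetBufferLen() / (2 * data.GetChannelNum());
    return 1000.0 * perChannel / data.GetSampleRate();
}

// Hypothetical helper: largest absolute sample value across all channels.
// Assumption: signed 16-bit samples in native byte order.
int peakAmplitude(AudioRawData& data) {
    const char* bytes = data.GetBuffer();
    int peak = 0;
    for (unsigned int i = 0; i + 1 < data.GetBufferLen(); i += 2) {
        std::int16_t sample;
        std::memcpy(&sample, bytes + i, sizeof sample);  // Avoids unaligned reads
        peak = std::max(peak, std::abs(static_cast<int>(sample)));
    }
    return peak;
}
```

For example, 640 bytes of mono audio at 32000 Hz hold 320 samples, or 10 ms.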

### YUVRawDataI420

```cpp
class YUVRawDataI420 {
public:
    virtual char* GetYBuffer() = 0;
    virtual char* GetUBuffer() = 0;
    virtual char* GetVBuffer() = 0;
    virtual char* GetAlphaBuffer() = 0;      // Optional alpha channel
    virtual char* GetBuffer() = 0;           // Full YUV buffer
    virtual unsigned int GetBufferLen() = 0;
    virtual unsigned int GetStreamWidth() = 0;
    virtual unsigned int GetStreamHeight() = 0;
    virtual unsigned int GetRotation() = 0;  // 0, 90, 180, 270
    virtual unsigned long long GetSourceID() = 0;
    virtual unsigned long long GetTimeStamp() = 0;
    virtual bool IsLimitedI420() = 0;
    
    // Reference counting
    virtual bool CanAddRef() = 0;
    virtual bool AddRef() = 0;
    virtual int Release() = 0;
};
```
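
In I420 the Y plane has one byte per pixel and the U and V planes are subsampled by two in each direction. This sketch copies the three planes into one contiguous frame, assuming even dimensions and tightly packed rows (no stride padding, which this reference does not mention). The class is a trimmed stand-in and `copyI420` is a hypothetical helper.

```cpp
#include <cassert>
#include <cstddef>
#include <cstring>
#include <vector>

// Trimmed stand-in for the SDK class.
class YUVRawDataI420 {
public:
    virtual ~YUVRawDataI420() = default;
    virtual char* GetYBuffer() = 0;
    virtual char* GetUBuffer() = 0;
    virtual char* GetVBuffer() = 0;
    virtual unsigned int GetStreamWidth() = 0;
    virtual unsigned int GetStreamHeight() = 0;
};

// Hypothetical helper: returns Y, then U, then V in a buffer the caller owns.
std::vector<char> copyI420(YUVRawDataI420& frame) {
    const std::size_t width = frame.GetStreamWidth();
    const std::size_t height = frame.GetStreamHeight();
    assert(width % 2 == 0 && height % 2 == 0);  // Assumption: even dimensions

    const std::size_t ySize = width * height;   // Assumption: no row padding
    const std::size_t uvSize = ySize / 4;       // (width / 2) * (height / 2)
    std::vector<char> out(ySize + 2 * uvSize);
    std::memcpy(out.data(), frame.GetYBuffer(), ySize);
    std::memcpy(out.data() + ySize, frame.GetUBuffer(), uvSize);
    std::memcpy(out.data() + ySize + uvSize, frame.GetVBuffer(), uvSize);
    return out;
}
```

The result is `width * height * 3 / 2` bytes and excludes the optional alpha channel.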

### IZoomVideoSDKRawDataPipeDelegate

```cpp
enum RawDataStatus {
    RawData_On,
    RawData_Off
};

class IZoomVideoSDKRawDataPipeDelegate {
public:
    virtual void onRawDataFrameReceived(YUVRawDataI420* data) = 0;
    virtual void onRawDataStatusChanged(RawDataStatus status) = 0;
};
```
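
A sink that processes frames on another thread can hold on to one through the reference-counting calls of `YUVRawDataI420`. A minimal sketch, assuming a frame is valid only during the callback unless `AddRef()` succeeds, and that each successful `AddRef()` needs one `Release()`. The interfaces are trimmed stand-ins and `LatestFrameSink` is a hypothetical class.

```cpp
#include <cassert>
#include <memory>
#include <mutex>
#include <utility>

// Trimmed stand-ins for the SDK declarations.
class YUVRawDataI420 {
public:
    virtual ~YUVRawDataI420() = default;
    virtual bool CanAddRef() = 0;
    virtual bool AddRef() = 0;
    virtual int Release() = 0;
};
enum RawDataStatus { RawData_On, RawData_Off };
class IZoomVideoSDKRawDataPipeDelegate {
public:
    virtual ~IZoomVideoSDKRawDataPipeDelegate() = default;
    virtual void onRawDataFrameReceived(YUVRawDataI420* data) = 0;
    virtual void onRawDataStatusChanged(RawDataStatus status) = 0;
};

// Calls Release() instead of delete. Assumption: one Release() per AddRef().
struct FrameReleaser {
    void operator()(YUVRawDataI420* frame) const { frame->Release(); }
};
using FramePtr = std::unique_ptr<YUVRawDataI420, FrameReleaser>;

// Hypothetical sink that keeps only the newest frame.
class LatestFrameSink : public IZoomVideoSDKRawDataPipeDelegate {
public:
    void onRawDataFrameReceived(YUVRawDataI420* data) override {
        assert(data != nullptr);
        if (!data->CanAddRef() || !data->AddRef()) return;  // Cannot retain: skip
        std::lock_guard<std::mutex> lock(mutex_);
        latest_.reset(data);  // Releases the previously held frame
    }

    void onRawDataStatusChanged(RawDataStatus status) override {
        if (status != RawData_Off) return;
        std::lock_guard<std::mutex> lock(mutex_);
        latest_.reset();  // Stream stopped: drop the stale frame
    }

    // Transfers the held frame (possibly null) to the caller.
    FramePtr take() {
        std::lock_guard<std::mutex> lock(mutex_);
        return std::move(latest_);
    }

private:
    std::mutex mutex_;
    FramePtr latest_;
};
```

Keeping only the newest frame bounds memory use when the consumer is slower than the stream, at the cost of dropped frames.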

---

## Virtual Device Interfaces

### IZoomVideoSDKVirtualAudioMic

```cpp
class IZoomVideoSDKAudioSender {
public:
    virtual ZoomVideoSDKErrors Send(char* data,
                                   unsigned int dataLength,
                                   int sampleRate) = 0;
};

class IZoomVideoSDKVirtualAudioMic {
public:
    virtual void onMicInitialize(IZoomVideoSDKAudioSender* sender) = 0; // Provides the sender
    virtual void onMicStartSend() = 0;
    virtual void onMicStopSend() = 0;
    virtual void onMicUninitialized() = 0;
};
```
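
A virtual mic stores the sender and pushes audio only between the start and stop callbacks. A minimal sketch, assuming 16-bit mono PCM, `dataLength` in bytes, and 10 ms chunks (the size the Linux virtual mic example uses). The interfaces are stand-ins and `PcmMic` is a hypothetical class.

```cpp
#include <algorithm>
#include <cassert>
#include <cstddef>
#include <mutex>
#include <utility>
#include <vector>

// Stand-ins for the SDK declarations.
enum ZoomVideoSDKErrors { ZoomVideoSDKErrors_Success = 0 };
class IZoomVideoSDKAudioSender {
public:
    virtual ~IZoomVideoSDKAudioSender() = default;
    virtual ZoomVideoSDKErrors Send(char* data, unsigned int dataLength, int sampleRate) = 0;
};
class IZoomVideoSDKVirtualAudioMic {
public:
    virtual ~IZoomVideoSDKVirtualAudioMic() = default;
    virtual void onMicInitialize(IZoomVideoSDKAudioSender* sender) = 0;
    virtual void onMicStartSend() = 0;
    virtual void onMicStopSend() = 0;
    virtual void onMicUninitialized() = 0;
};

// Hypothetical mic that plays a PCM buffer once.
class PcmMic : public IZoomVideoSDKVirtualAudioMic {
public:
    PcmMic(std::vector<char> pcm, int sampleRate) : pcm_(std::move(pcm)), rate_(sampleRate) {
        assert(rate_ >= 100);
    }
    void onMicInitialize(IZoomVideoSDKAudioSender* sender) override { Lock l(m_); sender_ = sender; }
    void onMicStartSend() override { Lock l(m_); sending_ = true; }
    void onMicStopSend() override { Lock l(m_); sending_ = false; }
    void onMicUninitialized() override { Lock l(m_); sender_ = nullptr; sending_ = false; }

    // Sends the next chunk; returns false if idle, finished, or Send() failed.
    bool sendNextChunk() {
        Lock l(m_);
        if (!sender_ || !sending_ || offset_ >= pcm_.size()) return false;
        // Assumption: 16-bit mono, so 10 ms = rate / 100 samples * 2 bytes.
        const std::size_t chunk = static_cast<std::size_t>(rate_ / 100) * 2;
        const std::size_t n = std::min(chunk, pcm_.size() - offset_);
        if (sender_->Send(pcm_.data() + offset_, static_cast<unsigned int>(n), rate_) !=
            ZoomVideoSDKErrors_Success) return false;
        offset_ += n;
        return true;
    }

private:
    using Lock = std::lock_guard<std::mutex>;
    std::mutex m_;
    std::vector<char> pcm_;
    int rate_;
    std::size_t offset_ = 0;
    IZoomVideoSDKAudioSender* sender_ = nullptr;
    bool sending_ = false;
};
```

A timer or worker thread calling `sendNextChunk()` every 10 ms would pace the audio in real time.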

### IZoomVideoSDKVirtualAudioSpeaker

```cpp
class IZoomVideoSDKVirtualAudioSpeaker {
public:
    virtual void onVirtualSpeakerMixedAudioReceived(AudioRawData* data_) = 0;
    virtual void onVirtualSpeakerOneWayAudioReceived(AudioRawData* data_,
                                                    IZoomVideoSDKUser* pUser) = 0;
    virtual void onVirtualSpeakerSharedAudioReceived(AudioRawData* data_) = 0;
};
```
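
The one-way callback identifies the speaking user, which makes per-participant capture possible. A minimal sketch that copies each user's audio into a separate buffer, assuming the data is valid only during the callback and that the user pointer is a stable key while the user is in the session. The interfaces are trimmed stand-ins and `PerUserSpeaker` is a hypothetical class.

```cpp
#include <cassert>
#include <map>
#include <mutex>
#include <vector>

// Trimmed stand-ins for the SDK declarations.
class IZoomVideoSDKUser {};
class AudioRawData {
public:
    virtual ~AudioRawData() = default;
    virtual char* GetBuffer() = 0;
    virtual unsigned int GetBufferLen() = 0;
};
class IZoomVideoSDKVirtualAudioSpeaker {
public:
    virtual ~IZoomVideoSDKVirtualAudioSpeaker() = default;
    virtual void onVirtualSpeakerMixedAudioReceived(AudioRawData* data_) = 0;
    virtual void onVirtualSpeakerOneWayAudioReceived(AudioRawData* data_,
                                                    IZoomVideoSDKUser* pUser) = 0;
    virtual void onVirtualSpeakerSharedAudioReceived(AudioRawData* data_) = 0;
};

// Hypothetical speaker that records each participant separately.
class PerUserSpeaker : public IZoomVideoSDKVirtualAudioSpeaker {
public:
    void onVirtualSpeakerMixedAudioReceived(AudioRawData*) override {}   // Ignored
    void onVirtualSpeakerSharedAudioReceived(AudioRawData*) override {}  // Ignored

    void onVirtualSpeakerOneWayAudioReceived(AudioRawData* data_,
                                            IZoomVideoSDKUser* pUser) override {
        assert(data_ != nullptr);
        const char* begin = data_->GetBuffer();
        std::lock_guard<std::mutex> lock(mutex_);
        // Assumption: pUser is a stable key for this participant.
        std::vector<char>& track = tracks_[pUser];
        track.insert(track.end(), begin, begin + data_->GetBufferLen());  // Copy out
    }

    // Returns and clears the audio collected so far for one user.
    std::vector<char> drain(IZoomVideoSDKUser* user) {
        std::lock_guard<std::mutex> lock(mutex_);
        std::vector<char> out;
        auto it = tracks_.find(user);
        if (it != tracks_.end()) out.swap(it->second);
        return out;
    }

private:
    std::mutex mutex_;
    std::map<IZoomVideoSDKUser*, std::vector<char>> tracks_;
};
```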

### IZoomVideoSDKVideoSource

```cpp
class IZoomVideoSDKVideoSender {
public:
    virtual ZoomVideoSDKErrors sendVideoFrame(char* frameBuffer,
                                             int width, int height,
                                             int frameLength,
                                             int rotation) = 0;
    // Alternative with Y, U, V planes
    virtual ZoomVideoSDKErrors sendVideoFrame(char* yBuffer, char* uBuffer, char* vBuffer,
                                             int width, int height,
                                             int frameLength,
                                             int rotation) = 0;
};

class IZoomVideoSDKVideoSource {
public:
    // Provides the sender, the supported capabilities, and a suggested capability
    virtual void onInitialize(IZoomVideoSDKVideoSender* sender,
                             IVideoSDKVector<VideoSourceCapability>* supportCapList,
                             VideoSourceCapability& suggestCap) = 0;
    virtual void onPropertyChange(IVideoSDKVector<VideoSourceCapability>* supportCapList,
                                 VideoSourceCapability suggestCap) = 0;
    virtual void onStartSend() = 0;
    virtual void onStopSend() = 0;
    virtual void onUninitialized() = 0;
};
```
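
A video source can adopt the suggested capability and resize its output when the properties change. A minimal sketch that sends black frames, assuming the single-buffer overload takes packed I420, `frameLength` is in bytes, and black is limited-range Y = 16, U = V = 128. The interfaces are trimmed stand-ins and `BlackFrameSource` is a hypothetical class.

```cpp
#include <algorithm>
#include <cassert>
#include <cstddef>
#include <mutex>
#include <vector>

// Trimmed stand-ins for the SDK declarations.
enum ZoomVideoSDKErrors { ZoomVideoSDKErrors_Success = 0 };
template <class T> class IVideoSDKVector;
struct VideoSourceCapability { unsigned int width, height, frame; };
class IZoomVideoSDKVideoSender {
public:
    virtual ~IZoomVideoSDKVideoSender() = default;
    virtual ZoomVideoSDKErrors sendVideoFrame(char* frameBuffer, int width, int height,
                                             int frameLength, int rotation) = 0;
};
class IZoomVideoSDKVideoSource {
public:
    virtual ~IZoomVideoSDKVideoSource() = default;
    virtual void onInitialize(IZoomVideoSDKVideoSender* sender,
                             IVideoSDKVector<VideoSourceCapability>* supportCapList,
                             VideoSourceCapability& suggestCap) = 0;
    virtual void onPropertyChange(IVideoSDKVector<VideoSourceCapability>* supportCapList,
                                 VideoSourceCapability suggestCap) = 0;
    virtual void onStartSend() = 0;
    virtual void onStopSend() = 0;
    virtual void onUninitialized() = 0;
};

// Hypothetical source that sends black frames at the suggested size.
class BlackFrameSource : public IZoomVideoSDKVideoSource {
public:
    void onInitialize(IZoomVideoSDKVideoSender* sender, IVideoSDKVector<VideoSourceCapability>*,
                      VideoSourceCapability& suggestCap) override {
        Lock l(m_);
        sender_ = sender;
        resize(suggestCap);
    }
    void onPropertyChange(IVideoSDKVector<VideoSourceCapability>*,
                          VideoSourceCapability suggestCap) override {
        Lock l(m_);
        resize(suggestCap);
    }
    void onStartSend() override { Lock l(m_); sending_ = true; }
    void onStopSend() override { Lock l(m_); sending_ = false; }
    void onUninitialized() override { Lock l(m_); sender_ = nullptr; sending_ = false; }

    // Intended to be called once per frame interval (1 / cap.frame seconds).
    bool sendFrame() {
        Lock l(m_);
        if (!sender_ || !sending_) return false;
        return sender_->sendVideoFrame(frame_.data(), static_cast<int>(cap_.width),
                                       static_cast<int>(cap_.height),
                                       static_cast<int>(frame_.size()), 0) ==
               ZoomVideoSDKErrors_Success;
    }

private:
    using Lock = std::lock_guard<std::mutex>;

    // Rebuilds the packed I420 buffer (assumed format); caller holds the lock.
    void resize(const VideoSourceCapability& cap) {
        assert(cap.width % 2 == 0 && cap.height % 2 == 0);
        cap_ = cap;
        const std::size_t ySize = static_cast<std::size_t>(cap.width) * cap.height;
        frame_.assign(ySize * 3 / 2, static_cast<char>(128));        // Neutral chroma
        std::fill_n(frame_.begin(), ySize, static_cast<char>(16));   // Black luma
    }

    std::mutex m_;
    IZoomVideoSDKVideoSender* sender_ = nullptr;
    VideoSourceCapability cap_{};
    std::vector<char> frame_;
    bool sending_ = false;
};
```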

### IZoomVideoSDKShareSource

```cpp
class IZoomVideoSDKShareSender {
public:
    virtual ZoomVideoSDKErrors sendShareFrame(char* frameBuffer,
                                             int width, int height,
                                             int frameLength) = 0;
    // Alternative with Y, U, V planes
    virtual ZoomVideoSDKErrors sendShareFrame(char* yBuffer, char* uBuffer, char* vBuffer,
                                             int width, int height,
                                             int frameLength,
                                             int rotation) = 0;
};

class IZoomVideoSDKShareSource {
public:
    virtual void onShareSendStarted(IZoomVideoSDKShareSender* pSender) = 0; // Provides the sender
    virtual void onShareSendStopped() = 0;
};
```
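
Here the sender arrives with the start callback rather than at initialization, so it can double as the "sharing is active" flag. A minimal sketch, assuming the single-buffer overload takes packed I420 and the sender is invalid after `onShareSendStopped()`. The interfaces are trimmed stand-ins and `FrameShareSource` is a hypothetical class.

```cpp
#include <cassert>
#include <cstddef>
#include <mutex>
#include <vector>

// Trimmed stand-ins for the SDK declarations.
enum ZoomVideoSDKErrors {
    ZoomVideoSDKErrors_Success = 0,
    ZoomVideoSDKErrors_Invalid_Parameter = 7,
    ZoomVideoSDKErrors_Session_Share_You_Are_Not_Sharing = 6003
};
class IZoomVideoSDKShareSender {
public:
    virtual ~IZoomVideoSDKShareSender() = default;
    virtual ZoomVideoSDKErrors sendShareFrame(char* frameBuffer, int width, int height,
                                             int frameLength) = 0;
};
class IZoomVideoSDKShareSource {
public:
    virtual ~IZoomVideoSDKShareSource() = default;
    virtual void onShareSendStarted(IZoomVideoSDKShareSender* pSender) = 0;
    virtual void onShareSendStopped() = 0;
};

// Hypothetical source that forwards caller-supplied frames while sharing.
class FrameShareSource : public IZoomVideoSDKShareSource {
public:
    void onShareSendStarted(IZoomVideoSDKShareSender* pSender) override {
        std::lock_guard<std::mutex> lock(mutex_);
        sender_ = pSender;
    }
    void onShareSendStopped() override {
        std::lock_guard<std::mutex> lock(mutex_);
        sender_ = nullptr;  // Assumption: the sender must not be used after this
    }

    ZoomVideoSDKErrors push(std::vector<char>& i420, int width, int height) {
        assert(width > 0 && height > 0);
        // Assumption: packed I420, so the size must be width * height * 3 / 2.
        const std::size_t expected =
            static_cast<std::size_t>(width) * static_cast<std::size_t>(height) * 3 / 2;
        if (i420.size() != expected) return ZoomVideoSDKErrors_Invalid_Parameter;
        std::lock_guard<std::mutex> lock(mutex_);
        if (!sender_) return ZoomVideoSDKErrors_Session_Share_You_Are_Not_Sharing;
        return sender_->sendShareFrame(i420.data(), width, height,
                                       static_cast<int>(i420.size()));
    }

private:
    std::mutex mutex_;
    IZoomVideoSDKShareSender* sender_ = nullptr;
};
```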

---

## Enumerations

### ZoomVideoSDKErrors

```cpp
enum ZoomVideoSDKErrors {
    ZoomVideoSDKErrors_Success = 0,
    ZoomVideoSDKErrors_Wrong_Usage = 1,
    ZoomVideoSDKErrors_Internal_Error = 2,
    ZoomVideoSDKErrors_Uninitialize = 3,
    ZoomVideoSDKErrors_Memory_Error = 4,
    ZoomVideoSDKErrors_Load_Module_Error = 5,
    ZoomVideoSDKErrors_UnLoad_Module_Error = 6,
    ZoomVideoSDKErrors_Invalid_Parameter = 7,
    ZoomVideoSDKErrors_Call_Too_Frequently = 8,
    ZoomVideoSDKErrors_No_Impl = 9,
    ZoomVideoSDKErrors_Dont_Support_Feature = 10,
    ZoomVideoSDKErrors_Unknown = 100,
    
    // Auth errors (1000+)
    ZoomVideoSDKErrors_Auth_Error = 1001,
    ZoomVideoSDKErrors_Auth_Empty_Key_or_Secret = 1002,
    ZoomVideoSDKErrors_Auth_Wrong_Key_or_Secret = 1003,
    ZoomVideoSDKErrors_Auth_DoesNot_Support_SDK = 1004,
    ZoomVideoSDKErrors_Auth_Disable_SDK = 1005,
    
    // Session errors (3000+)
    ZoomVideoSDKErrors_Session_Join_Failed = 3001,
    ZoomVideoSDKErrors_Session_No_Rights = 3002,
    ZoomVideoSDKErrors_Session_Already_In_Progress = 3003,
    ZoomVideoSDKErrors_Session_Dont_Support_SessionType = 3004,
    ZoomVideoSDKErrors_Session_Reconnecting = 3005,
    ZoomVideoSDKErrors_Session_Disconnecting = 3006,
    ZoomVideoSDKErrors_Session_Not_Started = 3007,
    ZoomVideoSDKErrors_Session_Need_Password = 3008,
    ZoomVideoSDKErrors_Session_Password_Wrong = 3009,
    ZoomVideoSDKErrors_Session_Remote_DB_Error = 3010,
    ZoomVideoSDKErrors_Session_Invalid_Param = 3011,
    
    // Audio/Video errors
    ZoomVideoSDKErrors_Session_Audio_Error = 4001,
    ZoomVideoSDKErrors_Session_Audio_No_Microphone = 4002,
    ZoomVideoSDKErrors_Session_Video_Error = 5001,
    ZoomVideoSDKErrors_Session_Video_Device_Error = 5002,
    
    // Share errors
    ZoomVideoSDKErrors_Session_Share_Error = 6001,
    ZoomVideoSDKErrors_Session_Share_Module_Not_Ready = 6002,
    ZoomVideoSDKErrors_Session_Share_You_Are_Not_Sharing = 6003,
    ZoomVideoSDKErrors_Session_Share_Type_Is_Not_Support = 6004,
    ZoomVideoSDKErrors_Session_Share_Internal_Error = 6005,
    
    ZoomVideoSDKErrors_Dont_Support_Multi_Stream_Video_User = 7001,
};
```
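
An `onError` handler usually has to decide what to do next rather than just log the code. One possible mapping is sketched here; the grouping is inferred from the enumerator names and is an assumption, the enum is a trimmed stand-in, and `Action` and `nextAction` are hypothetical.

```cpp
#include <cassert>

// Trimmed stand-in for the SDK enum.
enum ZoomVideoSDKErrors {
    ZoomVideoSDKErrors_Success = 0,
    ZoomVideoSDKErrors_Call_Too_Frequently = 8,
    ZoomVideoSDKErrors_Unknown = 100,
    ZoomVideoSDKErrors_Auth_Error = 1001,
    ZoomVideoSDKErrors_Auth_Empty_Key_or_Secret = 1002,
    ZoomVideoSDKErrors_Auth_Wrong_Key_or_Secret = 1003,
    ZoomVideoSDKErrors_Session_Reconnecting = 3005,
    ZoomVideoSDKErrors_Session_Need_Password = 3008,
    ZoomVideoSDKErrors_Session_Password_Wrong = 3009,
};

// Hypothetical follow-up actions.
enum class Action { Wait, RetryLater, FixCredentials, AskPassword, Abort };

// Assumption: the grouping below is inferred from the names, not documented.
Action nextAction(ZoomVideoSDKErrors err) {
    assert(err != ZoomVideoSDKErrors_Success);  // Only meaningful for failures
    switch (err) {
        case ZoomVideoSDKErrors_Session_Reconnecting:
            return Action::Wait;
        case ZoomVideoSDKErrors_Call_Too_Frequently:
            return Action::RetryLater;
        case ZoomVideoSDKErrors_Auth_Error:
        case ZoomVideoSDKErrors_Auth_Empty_Key_or_Secret:
        case ZoomVideoSDKErrors_Auth_Wrong_Key_or_Secret:
            return Action::FixCredentials;
        case ZoomVideoSDKErrors_Session_Need_Password:
        case ZoomVideoSDKErrors_Session_Password_Wrong:
            return Action::AskPassword;
        default:
            return Action::Abort;
    }
}
```

Switching on enumerator names instead of numeric ranges keeps the handler independent of the exact values in the installed headers.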

### Resolution Options

```cpp
enum ZoomVideoSDKResolution {
    ZoomVideoSDKResolution_90P,
    ZoomVideoSDKResolution_180P,
    ZoomVideoSDKResolution_360P,
    ZoomVideoSDKResolution_720P,
    ZoomVideoSDKResolution_1080P
};
```
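
For capacity planning it can help to estimate the raw frame size at each resolution. A minimal sketch, assuming a 16:9 aspect ratio; actual frames may differ, so `GetStreamWidth()` and `GetStreamHeight()` remain the values to use per frame. `nominalSize` and `i420Bytes` are hypothetical helpers.

```cpp
#include <cassert>
#include <cstddef>

// Stand-ins for the SDK declarations.
enum ZoomVideoSDKResolution {
    ZoomVideoSDKResolution_90P,
    ZoomVideoSDKResolution_180P,
    ZoomVideoSDKResolution_360P,
    ZoomVideoSDKResolution_720P,
    ZoomVideoSDKResolution_1080P
};
struct ZoomVideoSDKViewSize { int width; int height; };

// Hypothetical helper. Assumption: widths follow a 16:9 aspect ratio.
ZoomVideoSDKViewSize nominalSize(ZoomVideoSDKResolution res) {
    switch (res) {
        case ZoomVideoSDKResolution_90P:   return {160, 90};
        case ZoomVideoSDKResolution_180P:  return {320, 180};
        case ZoomVideoSDKResolution_360P:  return {640, 360};
        case ZoomVideoSDKResolution_720P:  return {1280, 720};
        case ZoomVideoSDKResolution_1080P: return {1920, 1080};
    }
    assert(false && "unknown resolution");
    return {0, 0};
}

// Hypothetical helper: I420 uses 1.5 bytes per pixel.
std::size_t i420Bytes(ZoomVideoSDKResolution res) {
    const ZoomVideoSDKViewSize size = nominalSize(res);
    return static_cast<std::size_t>(size.width) * static_cast<std::size_t>(size.height) * 3 / 2;
}
```

Under that assumption a 720P frame takes 1280 * 720 * 3 / 2 = 1,382,400 bytes.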

### Recording Status

```cpp
enum RecordingStatus {
    Recording_Start,
    Recording_Stop,
    Recording_Pause,
    Recording_Connecting,
    Recording_DiskFull
};
```

### Memory Mode

```cpp
enum ZoomVideoSDKRawDataMemoryMode {
    ZoomVideoSDKRawDataMemoryModeStack,
    ZoomVideoSDKRawDataMemoryModeHeap
};
```

---

## Essential Headers

```cpp
#include "zoom_video_sdk_api.h"              // CreateZoomVideoSDKObj, DestroyZoomVideoSDKObj
#include "zoom_video_sdk_interface.h"        // IZoomVideoSDK
#include "zoom_video_sdk_delegate_interface.h" // IZoomVideoSDKDelegate
#include "zoom_video_sdk_def.h"              // Structures, enums
#include "zoom_video_sdk_platform.h"         // Platform definitions
#include "zoom_sdk_raw_data_def.h"           // Raw data types

// Helpers
#include "helpers/zoom_video_sdk_user_helper_interface.h"
#include "helpers/zoom_video_sdk_audio_helper_interface.h"
#include "helpers/zoom_video_sdk_video_helper_interface.h"
#include "helpers/zoom_video_sdk_share_helper_interface.h"
#include "helpers/zoom_video_sdk_chat_helper_interface.h"
#include "helpers/zoom_video_sdk_recording_helper_interface.h"
#include "helpers/zoom_video_sdk_livestream_helper_interface.h"
#include "helpers/zoom_video_sdk_livetranscription_helper_interface.h"
#include "helpers/zoom_video_sdk_cmd_channel_interface.h"
#include "helpers/zoom_video_sdk_phone_helper_interface.h"
#include "helpers/zoom_video_sdk_audio_send_rawdata_interface.h"
#include "helpers/zoom_video_sdk_video_source_helper_interface.h"
```

---

## Additional Resources

- **Official Docs**: https://developers.zoom.us/docs/video-sdk/linux/
- **API Reference**: https://marketplacefront.zoom.us/sdk/custom/linux/
- **Sample Code**: https://github.com/zoom/videosdk-linux-raw-recording-sample
- **Dev Forum**: https://devforum.zoom.us
