# Common Build Errors

## CMake Errors

### Error: "Could not find glib-2.0"

```bash
sudo apt install -y libglib2.0-dev
```
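
A minimal check that the package is visible afterwards, assuming the build looks up GLib through `pkg-config`. The `check_pkg` helper is hypothetical.

```bash
# Hypothetical helper: report whether pkg-config can see a module.
check_pkg() {
    if pkg-config --exists "$1" 2>/dev/null; then
        echo "found $1 $(pkg-config --modversion "$1")"
    else
        echo "missing $1"
    fi
}

check_pkg glib-2.0
```

The helper also prints `missing` when `pkg-config` itself is not installed, so check for that tool too.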

### Error: "CMake version too old"

```bash
# Install latest CMake
wget -O - https://apt.kitware.com/keys/kitware-archive-latest.asc | gpg --dearmor - | sudo tee /etc/apt/trusted.gpg.d/kitware.gpg
sudo apt-add-repository 'deb https://apt.kitware.com/ubuntu/ focal main'
sudo apt update
sudo apt install -y cmake
```
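
A small sketch for confirming that the CMake on your `PATH` is new enough, assuming GNU `sort -V` is available. The `version_ge` helper is a placeholder. The `3.10` minimum matches the Video SDK Linux CMakeLists.txt template; use the value from your project's `cmake_minimum_required` if it differs.

```bash
# Hypothetical helper: succeed when version $1 >= version $2.
version_ge() {
    [ "$(printf '%s\n%s\n' "$2" "$1" | sort -V | head -n 1)" = "$2" ]
}

required="3.10"  # Replace with your cmake_minimum_required value if it differs
if command -v cmake >/dev/null 2>&1; then
    # The first line reads "cmake version X.Y.Z"; take the third field.
    installed="$(cmake --version | awk 'NR == 1 {print $3}')"
    if version_ge "$installed" "$required"; then
        echo "CMake $installed is new enough"
    else
        echo "CMake $installed is older than $required"
    fi
else
    echo "cmake is not on PATH"
fi
```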

## Linker Errors

### Error: "undefined reference to `CreateZoomVideoSDKObj'"

**Cause**: The target is not linked against `libvideosdk.so`.

**Solution**:
```cmake
# link_directories() only affects targets created after it: call it before add_executable()
link_directories(${CMAKE_SOURCE_DIR}/lib/zoom_video_sdk)
target_link_libraries(${PROJECT_NAME} videosdk)
```
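
If the error persists, one way to rule out a wrong or incomplete library file is to check that it exports the symbol. This sketch assumes GNU binutils `nm` and that you run it from the project root; `exports_symbol` is a hypothetical helper.

```bash
# Hypothetical helper: succeed when shared library $1 defines dynamic symbol $2.
exports_symbol() {
    nm -D --defined-only "$1" 2>/dev/null | grep -w "$2" >/dev/null
}

lib="lib/zoom_video_sdk/libvideosdk.so"  # Assumption: relative to the project root
if exports_symbol "$lib" CreateZoomVideoSDKObj; then
    echo "symbol present: check the CMake link settings"
else
    echo "symbol not found: check the library path and SDK package"
fi
```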

### Error: Missing Qt symbols

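**Solution**: Link the Qt5 libraries. These are bare library names, so the directory that contains them must also be on the linker search path: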
```cmake
target_link_libraries(${PROJECT_NAME}
    videosdk
    Qt5Core Qt5Gui Qt5Network Qt5Qml Qt5Quick
)
```
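
A bare name such as `Qt5Core` becomes `-lQt5Core`, and for a shared library the linker then looks for the unversioned file `libQt5Core.so`. A minimal sketch for spotting missing names, assuming the Qt libraries live in one directory; the `missing_libs` helper and the `qt_dir` path are assumptions.

```bash
# Hypothetical helper: print each name that has no lib<name>.so in directory $1.
missing_libs() {
    local dir="$1" name
    shift
    for name in "$@"; do
        [ -e "$dir/lib$name.so" ] || echo "$name"
    done
}

qt_dir="lib/zoom_video_sdk"  # Assumption: point this at your Qt5 library directory
missing_libs "$qt_dir" Qt5Core Qt5Gui Qt5Network Qt5Qml Qt5Quick
```

If only a versioned file such as `libQt5Core.so.5` exists, an unversioned symlink to it lets the linker resolve the name.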

## Header Include Errors

### Error: "zoom_video_sdk_api.h: No such file or directory"

**Solution**: Add the SDK header directories to the include path:
```cmake
include_directories(
    ${CMAKE_SOURCE_DIR}/include
    ${CMAKE_SOURCE_DIR}/include/zoom_video_sdk
)
```
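
If your SDK copy uses a different layout, a quick sketch like this shows which directory to add. It assumes you run it from the project root; `find_header_dir` is a hypothetical helper.

```bash
# Hypothetical helper: print every directory under $1 that contains header $2.
find_header_dir() {
    find "$1" -type f -name "$2" -exec dirname {} \; 2>/dev/null || true
}

find_header_dir . zoom_video_sdk_api.h
```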

### Error: "helpers/zoom_video_sdk_*.h: No such file"

**Solution**: Add both directories to the include path, since `helpers/` includes resolve relative to `include/zoom_video_sdk`:
```cmake
include_directories(
    ${CMAKE_SOURCE_DIR}/include
    ${CMAKE_SOURCE_DIR}/include/zoom_video_sdk  # For helpers/ relative includes
)
```
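
A simplified sketch of the lookup: the compiler appends the included path to each include directory in order and takes the first file that exists. It ignores system directories and the directory of the including file. The `resolve_include` helper and the header name `zoom_video_sdk_example.h` are hypothetical; substitute the header from your error message.

```bash
# Hypothetical helper: print the first "<dir>/<header>" that exists.
resolve_include() {
    local header="$1" dir
    shift
    for dir in "$@"; do
        if [ -f "$dir/$header" ]; then
            echo "$dir/$header"
            return 0
        fi
    done
    return 1
}

# Assumption: placeholder header name, run from the project root
resolve_include helpers/zoom_video_sdk_example.h include include/zoom_video_sdk \
    || echo "not found in the given include directories"
```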

## Runtime Errors

### Error: "libvideosdk.so: cannot open shared object file"

**Solution**: Add the SDK library directory to the dynamic loader's search path:
```bash
export LD_LIBRARY_PATH=$LD_LIBRARY_PATH:/path/to/lib/zoom_video_sdk
```

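Or embed the path in the binary with RPATH (`BUILD_RPATH` needs CMake 3.8 or later). This `INSTALL_RPATH` points into the source tree, so the installed binary only finds the library where that same path exists: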
```cmake
set_target_properties(${PROJECT_NAME} PROPERTIES
    BUILD_RPATH "${CMAKE_SOURCE_DIR}/lib/zoom_video_sdk"
    INSTALL_RPATH "${CMAKE_SOURCE_DIR}/lib/zoom_video_sdk"
)
```
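
A minimal way to verify either fix, assuming glibc's `ldd` and binutils `readelf`. The binary path `build/my_app` and the `unresolved_libs` helper are hypothetical.

```bash
# Hypothetical helper: read ldd output on stdin, print libraries marked "not found".
unresolved_libs() {
    awk '/not found/ {print $1}'
}

app="build/my_app"  # Assumption: replace with your executable
if [ -x "$app" ]; then
    ldd "$app" | unresolved_libs
    # Show the search path embedded in the binary, if any.
    readelf -d "$app" | grep -E 'RPATH|RUNPATH' || echo "no RPATH/RUNPATH set"
fi
```

A `RUNPATH` entry applies only to the binary's direct dependencies, so libraries that `libvideosdk.so` itself needs can still show up as unresolved.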

## Compiler Errors

### Error: "ISO C++17 does not allow dynamic exception specifications"

**Solution**: SDK requires C++17:
```cmake
set(CMAKE_CXX_STANDARD 17)
set(CMAKE_CXX_STANDARD_REQUIRED ON)
```
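
A rough sketch for listing the declarations that trigger this message, assuming GNU `grep` and sources under `src` and `include`. The `find_dynamic_specs` helper is hypothetical and the pattern is a heuristic, not a parser.

```bash
# Hypothetical helper: list lines with a non-empty throw(...) after a closing parenthesis.
find_dynamic_specs() {
    grep -rnE --include='*.h' --include='*.hpp' --include='*.cpp' \
        '\)[[:space:]]*(const[[:space:]]*)?throw[[:space:]]*\([[:space:]]*[^)[:space:]]' \
        "$@" 2>/dev/null || true
}

find_dynamic_specs src include  # Assumption: your source directories
```

The pattern skips the empty `throw()`, which C++17 still accepts, but it can also match statements like `if (x) throw (err);`, so review each hit.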

### Error: "pure virtual method called"

**Cause**: Missing IZoomVideoSDKDelegate method implementations.

**Solution**: Implement ALL delegate methods (even empty stubs).
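
To see which delegate methods still need a stub, a rough sketch can compare the interface header with your class. It assumes each pure virtual declaration sits on one line and only compares names, not signatures. The `missing_overrides` helper and both file paths are hypothetical.

```bash
# Hypothetical helper: print pure virtual method names from header $1
# that never appear in file $2.
missing_overrides() {
    local name
    sed -nE 's/.*virtual[^(]*[[:space:]*&]([A-Za-z_][A-Za-z0-9_]*)[[:space:]]*\(.*=[[:space:]]*0[[:space:]]*;.*/\1/p' "$1" |
    while read -r name; do
        grep -qw "$name" "$2" || echo "$name"
    done
}

header="path/to/delegate_header.h"  # Assumption: header declaring IZoomVideoSDKDelegate
impl="src/my_delegate.h"            # Assumption: your delegate class
if [ -f "$header" ] && [ -f "$impl" ]; then
    missing_overrides "$header" "$impl"
fi
```

Marking each stub `override` lets the compiler catch signature mismatches that this name check misses.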
