# Common Issues and Solutions

## Session Join Issues

### Issue: "Failed to join session" (no error details)

**Causes**:
1. Invalid JWT token
2. Session name doesn't match JWT `tpc` claim
3. Wrong SDK credentials
4. Expired token

**Solution**:
```python
# Regenerate JWT token
import jwt
import time

payload = {
    "app_key": SDK_KEY,
    "iat": int(time.time()) - 30,
    "exp": int(time.time()) + 7200,
    "tpc": "exact-session-name",  # MUST match sessionName
    "role_type": 1  # 0=participant, 1=host
}
token = jwt.encode(payload, SDK_SECRET, algorithm="HS256")
```
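
To rule out a mismatched session name or an expired token, it can help to log the claims of the token the client actually received. A minimal sketch, assuming a standard three-part JWT (`header.payload.signature`); `base64UrlDecode` and `jwtPayload` are hypothetical helpers, not SDK functions.

```cpp
#include <cstdint>
#include <string>

// Hypothetical helper: decodes base64url text, stopping at padding
// or at the first character outside the alphabet.
std::string base64UrlDecode(const std::string& in) {
    static const std::string alphabet =
        "ABCDEFGHIJKLMNOPQRSTUVWXYZabcdefghijklmnopqrstuvwxyz0123456789-_";
    std::string out;
    std::uint32_t buffer = 0;
    int bits = 0;
    for (char c : in) {
        const std::size_t value = alphabet.find(c);
        if (value == std::string::npos) break;
        buffer = (buffer << 6) | static_cast<std::uint32_t>(value);
        bits += 6;
        if (bits >= 8) {  // a full byte is available
            bits -= 8;
            out.push_back(static_cast<char>((buffer >> bits) & 0xFF));
        }
    }
    return out;
}

// Hypothetical helper: returns the JSON payload of a JWT, or "" if the
// token has fewer than three parts. Does NOT verify the signature.
std::string jwtPayload(const std::string& token) {
    const std::size_t first = token.find('.');
    if (first == std::string::npos) return {};
    const std::size_t second = token.find('.', first + 1);
    if (second == std::string::npos) return {};
    return base64UrlDecode(token.substr(first + 1, second - first - 1));
}
```

Compare the logged `tpc` with `sessionName` and `exp` with the current time. Because the signature is not checked, a wrong `SDK_SECRET` will not show up here.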

### Issue: "Authentication failed"

**Solution**: Verify that the `SDK_KEY` and `SDK_SECRET` used to generate the JWT are correct and come from the same credential pair.

### Issue: Session requires password

**Solution**: Set the password on the session context before joining:
```cpp
session_context.sessionPassword = "password";
```

## Audio Issues

### Issue: No audio callbacks

**Cause**: PulseAudio not configured.

**Solution**: See [PulseAudio Setup](pulseaudio-setup.md).

### Issue: Audio on headless Linux

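**Solution**: Use virtual audio devices. `VirtualSpeaker` and `VirtualMic` are your own implementations of the SDK's virtual speaker and microphone interfaces: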
```cpp
session_context.virtualAudioSpeaker = new VirtualSpeaker();
session_context.virtualAudioMic = new VirtualMic();
```

## Video Issues

### Issue: "Linux has no Canvas API!"

**Solution**: Receive frames through the Raw Data Pipe and render or process them yourself. See [Raw Data vs Canvas](../concepts/raw-data-vs-canvas.md).

### Issue: Video frames not received

**Cause**: The application has not subscribed to the user's video pipe.

**Solution**:
```cpp
void onUserVideoStatusChanged(..., IVideoSDKVector<IZoomVideoSDKUser*>* userList) override {
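    if (!userList) return;
    for (int i = 0; i < userList->GetCount(); i++) {
        IZoomVideoSDKUser* user = userList->GetItem(i);
        if (!user) continue;
        IZoomVideoSDKRawDataPipe* pipe = user->GetVideoPipe();
        if (!pipe) continue;
        // videoDelegate receives the raw frames for this pipe
        pipe->subscribe(ZoomVideoSDKResolution_720P, videoDelegate);
    }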
}
```
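
If the status callback fires more than once for the same user, the loop above will subscribe repeatedly. A minimal sketch of one way to avoid that, assuming the user pointer stays stable while the user is in the session; `SubscriptionTracker` is a hypothetical helper, not part of the SDK.

```cpp
#include <unordered_set>

// Hypothetical helper: remembers which users already have a subscription.
// Assumption: a user's pointer is stable for as long as they are in the session.
class SubscriptionTracker {
public:
    // Calls subscribe() only for users not yet tracked. Returns true when a new
    // subscription was recorded; failures are not recorded, so they can be retried.
    template <typename SubscribeFn>
    bool ensureSubscribed(const void* user, SubscribeFn subscribe) {
        if (!user || subscribed_.count(user) > 0) return false;
        if (!subscribe()) return false;
        subscribed_.insert(user);
        return true;
    }

    // Drops the record so the user can be subscribed again later.
    void forget(const void* user) { subscribed_.erase(user); }

private:
    std::unordered_set<const void*> subscribed_;
};
```

Inside the loop, pass a lambda that calls `pipe->subscribe(...)` and returns whether it succeeded. Call `forget()` when the user's video turns on or off, so the user is re-subscribed, and unsubscribe and call `forget()` when the user leaves.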

## Build Issues

### Issue: "libQt5Core.so.5: not found"

**Solution**: See [Qt Dependencies](qt-dependencies.md).
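
To check whether the library is reachable through `LD_LIBRARY_PATH`, a small standalone diagnostic can walk the search path. A minimal sketch; `findInSearchPath` is a hypothetical helper, and it ignores the loader's other sources (RPATH/RUNPATH, the loader cache, default directories).

```cpp
#include <string>
#include <unistd.h>

// Hypothetical helper: returns the first readable path to `library` in an
// LD_LIBRARY_PATH-style list, or "" if none is found.
std::string findInSearchPath(const std::string& searchPath,
                             const std::string& library) {
    if (searchPath.empty()) return {};
    std::size_t start = 0;
    while (start <= searchPath.size()) {
        std::size_t end = searchPath.find_first_of(":;", start);
        if (end == std::string::npos) end = searchPath.size();
        std::string dir = searchPath.substr(start, end - start);
        if (dir.empty()) dir = ".";  // an empty entry means the current directory
        const std::string candidate = dir + "/" + library;
        // access() follows symlinks, so a dangling symlink counts as missing.
        if (access(candidate.c_str(), R_OK) == 0) return candidate;
        start = end + 1;
    }
    return {};
}
```

Pass the value of `LD_LIBRARY_PATH` and `"libQt5Core.so.5"`. An empty result suggests a missing directory entry or a missing or broken symlink.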

### Issue: Undefined reference to SDK symbols

**Solution**: See [Build Errors](build-errors.md).

## Memory Issues

### Issue: Crashes with large video frames

**Solution**: Use heap memory mode for raw video data, set before initializing the SDK:
```cpp
init_params.videoRawDataMemoryMode = ZoomVideoSDKRawDataMemoryModeHeap;
```
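
The same concern applies to your own buffers: a single frame is large enough that fixed-size local arrays are risky. A minimal sketch, assuming frames arrive as tightly packed I420 planes (no row padding); `i420FrameBytes` and `copyI420Frame` are hypothetical helpers.

```cpp
#include <cstddef>
#include <vector>

// Hypothetical helper: full-resolution Y plane plus two quarter-size chroma planes.
constexpr std::size_t i420FrameBytes(std::size_t width, std::size_t height) {
    return width * height + 2 * ((width + 1) / 2) * ((height + 1) / 2);
}

// Hypothetical helper: copies the three planes into one heap-backed buffer.
// Assumption: planes are tightly packed (stride equals plane width).
std::vector<char> copyI420Frame(const char* y, const char* u, const char* v,
                                std::size_t width, std::size_t height) {
    const std::size_t lumaBytes = width * height;
    const std::size_t chromaBytes = ((width + 1) / 2) * ((height + 1) / 2);
    std::vector<char> frame;
    frame.reserve(i420FrameBytes(width, height));
    frame.insert(frame.end(), y, y + lumaBytes);
    frame.insert(frame.end(), u, u + chromaBytes);
    frame.insert(frame.end(), v, v + chromaBytes);
    return frame;
}
```

Under that assumption, a 1280x720 frame takes 1,382,400 bytes and a 1920x1080 frame takes 3,110,400 bytes.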

## SDK Init Error 7 (Invalid_Parameter)

`sdk->initialize(initParams)` returns error code 7 when:

1. **Domain is wrong** - Must be `"https://zoom.us"` (with protocol). Plain `"zoom.us"` causes error 7.
2. **PulseAudio is not running** - Headless Linux requires PulseAudio. See [PulseAudio Setup](pulseaudio-setup.md).
3. **`~/.config/zoomus.conf` is missing** - The file must exist with this content:
   ```
   [General]
   system.audio.type=default
   ```
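
Because all three causes produce the same code, checking them before `initialize()` can narrow things down. A minimal sketch, assuming the `pulseaudio` binary is on `PATH`; `pulseAudioRunning` and `preflightInit` are hypothetical helpers, not SDK functions.

```cpp
#include <cstdlib>
#include <fstream>
#include <string>
#include <vector>

// Hypothetical helper: `pulseaudio --check` exits 0 when the current
// user's daemon is running. Assumption: pulseaudio is on PATH.
bool pulseAudioRunning() {
    return std::system("pulseaudio --check > /dev/null 2>&1") == 0;
}

// Hypothetical helper: returns one message per known cause of error 7.
std::vector<std::string> preflightInit(const std::string& domain,
                                       const std::string& confPath,
                                       bool pulseRunning) {
    std::vector<std::string> problems;
    if (domain != "https://zoom.us") {
        problems.push_back("domain must be https://zoom.us");
    }
    if (!pulseRunning) {
        problems.push_back("PulseAudio is not running");
    }

    // A missing file and a file without the setting are both reported.
    std::ifstream conf(confPath);
    bool hasAudioType = false;
    for (std::string line; std::getline(conf, line);) {
        if (line == "system.audio.type=default") hasAudioType = true;
    }
    if (!hasAudioType) {
        problems.push_back("zoomus.conf missing or lacks system.audio.type=default");
    }
    return problems;
}
```

`std::ifstream` does not expand `~`, so build `confPath` from the `HOME` environment variable, and pass `pulseAudioRunning()` as the last argument.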

## GLib Main Loop Required

The SDK internally uses Qt/GLib for event dispatching. A `while (running) { sleep(500ms); }` loop does NOT work: it never dispatches pending events, so `onSessionJoin` and all other delegate callbacks will never fire.

You MUST use a GLib main loop:

```cpp
#include <glib.h>

static GMainLoop* loop = nullptr;

gboolean timeout_callback(gpointer data) {
    return TRUE;
}

loop = g_main_loop_new(NULL, FALSE);
g_timeout_add(100, timeout_callback, loop);
g_main_loop_run(loop);

if (loop) g_main_loop_quit(loop);
```

See [Session Join Pattern](../examples/session-join-pattern.md) for the complete working example.
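
To see why sleeping is not enough, it may help to model the loop as a queue that someone has to drain. This is a simplified toy model, not how GLib or the SDK is implemented; `ToyEventLoop` is a hypothetical name.

```cpp
#include <deque>
#include <functional>
#include <utility>

// Hypothetical, single-threaded toy model of an event loop.
class ToyEventLoop {
public:
    // Queues a callback without running it.
    void post(std::function<void()> callback) {
        pending_.push_back(std::move(callback));
    }

    // Runs queued callbacks until the queue is empty; returns how many ran.
    int dispatchPending() {
        int dispatched = 0;
        while (!pending_.empty()) {
            std::function<void()> callback = std::move(pending_.front());
            pending_.pop_front();
            callback();
            ++dispatched;
        }
        return dispatched;
    }

private:
    std::deque<std::function<void()>> pending_;
};
```

In this model, a posted callback sits in the queue until `dispatchPending()` is called, no matter how long the thread sleeps. `g_main_loop_run()` plays the dispatching role in the real program.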

## All SDK Calls Must Be Made from the Main Thread

ALL Zoom Video SDK API calls must be made from the GLib main thread. Calling SDK methods from a `std::thread` or any other background thread returns `ZoomVideoSDKErrors_Internal_Error` (error code 2).
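
To find the offending call site, one option is to record the main thread's ID at startup and check it before each SDK call. A minimal sketch, assuming the guard is constructed on the thread that runs the GLib main loop; `SdkThreadGuard` is a hypothetical helper.

```cpp
#include <thread>

// Hypothetical helper: remembers the thread it was constructed on.
// Assumption: it is constructed on the thread that runs the GLib main loop.
class SdkThreadGuard {
public:
    SdkThreadGuard() : owner_(std::this_thread::get_id()) {}

    // True when `id` (by default, the calling thread) is the recorded thread.
    bool isSdkThread(std::thread::id id = std::this_thread::get_id()) const {
        return id == owner_;
    }

private:
    std::thread::id owner_;
};
```

Asserting or logging on `isSdkThread()` just before an SDK call points at the caller directly instead of leaving only a generic error code 2.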

Use `g_idle_add()` to schedule SDK calls from background threads:

```cpp
struct CallContext {
    IZoomVideoSDK* sdk;
    std::string data;
};

static gboolean executeOnMainThread(gpointer data) {
    auto* ctx = static_cast<CallContext*>(data);
    // Make SDK calls here — this runs on the GLib main thread
    delete ctx;
    return G_SOURCE_REMOVE;
}

// From a background thread:
auto* ctx = new CallContext{sdk_, someData};
g_idle_add(executeOnMainThread, ctx);
```

`g_idle_add()` is thread-safe: it queues the callback onto the GLib main loop, which runs it on the main thread. See [Command Channel](../examples/command-channel.md) for a real-world example.
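
Writing one context struct per call gets repetitive, so the pattern can be generalized to accept any lambda. A minimal sketch; `runOnMainThread` and the two aliases are hypothetical, and the aliases are assumed to match `GSourceFunc` and the signature of `g_idle_add()` so the helper compiles without GLib headers.

```cpp
#include <functional>
#include <memory>
#include <utility>

// Assumption: these mirror GSourceFunc and g_idle_add()
// (gboolean = int, gpointer = void*, guint = unsigned int).
using IdleFunc = int (*)(void*);
using IdleAdd = unsigned int (*)(IdleFunc, void*);

// Hypothetical helper: hands `task` to the scheduler, which runs it once later.
void runOnMainThread(IdleAdd idleAdd, std::function<void()> task) {
    auto* heapTask = new std::function<void()>(std::move(task));
    idleAdd(
        [](void* data) -> int {
            // Take ownership so the task is freed after it runs.
            std::unique_ptr<std::function<void()>> owned(
                static_cast<std::function<void()>*>(data));
            (*owned)();
            return 0;  // same value as G_SOURCE_REMOVE: do not run again
        },
        heapTask);
}
```

From a background thread, call it as `runOnMainThread(g_idle_add, [=] { /* SDK calls */ })`. Capture by value, since the lambda may run after the calling scope has ended.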

## Quick Diagnostic Checklist

- [ ] PulseAudio installed and configured
- [ ] `~/.config/zoomus.conf` exists
- [ ] Qt5 libraries copied from SDK
- [ ] Qt5 symlinks created
- [ ] `LD_LIBRARY_PATH` set correctly
- [ ] JWT token valid and not expired
- [ ] Session name matches JWT `tpc` claim
- [ ] All delegate methods implemented
- [ ] Using heap memory mode
- [ ] Subscribing to video pipes in the correct callbacks (e.g. `onUserVideoStatusChanged`)
- [ ] Domain set to `"https://zoom.us"` (with protocol)
- [ ] Using GLib main loop (not a while/sleep loop)
- [ ] SDK calls made from main thread only (use `g_idle_add()` from background threads)

## Error Codes

| Code | Name | Meaning |
|------|------|---------|
| 0 | Success | Operation succeeded |
| 2 | Internal_Error | SDK method called from wrong thread (use `g_idle_add()`) |
| 7 | Invalid_Parameter | Wrong domain, missing PulseAudio, or missing `zoomus.conf` |
| 1001 | Auth_Error | Authentication failed |
| 1003 | Auth_Wrong_Token | Invalid JWT |
| 1004 | Auth_Expired_Token | JWT expired |
| 3001 | Session_Join_Failed | Failed to join |
| 3008 | Session_Need_Password | Password required |
| 3009 | Session_Password_Wrong | Wrong password |
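
Logging a hint next to the raw code makes failures easier to read. A minimal sketch that copies the numeric values from this table; `describeSdkError` is a hypothetical helper, and the values are assumed to match your SDK version, so check them against the error enum in your SDK headers.

```cpp
#include <string>

// Hypothetical helper: maps an error code to a short troubleshooting hint.
// Assumption: numeric values match the installed SDK version's error enum.
std::string describeSdkError(int code) {
    switch (code) {
        case 0:    return "Success";
        case 2:    return "Internal_Error: SDK method called from wrong thread";
        case 7:    return "Invalid_Parameter: check domain, PulseAudio, zoomus.conf";
        case 1001: return "Auth_Error: authentication failed";
        case 1003: return "Auth_Wrong_Token: invalid JWT";
        case 1004: return "Auth_Expired_Token: JWT expired";
        case 3001: return "Session_Join_Failed: failed to join";
        case 3008: return "Session_Need_Password: password required";
        case 3009: return "Session_Password_Wrong: wrong password";
        default:   return "Unlisted error code " + std::to_string(code);
    }
}
```

In application code, switching on the SDK's enum constants instead of integer literals avoids depending on these numbers.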

## Getting Help

1. Check [Official Docs](https://developers.zoom.us/docs/video-sdk/linux/)
2. Search [Dev Forum](https://devforum.zoom.us/)
3. Review [GitHub Samples](https://github.com/zoom/videosdk-linux-raw-recording-sample)
