# PulseAudio Setup for Linux

## Why PulseAudio is Required

The Zoom Video SDK for Linux **requires PulseAudio** for its raw audio functions. Without it, raw audio data callbacks will not work.

## Installation

```bash
sudo apt update
sudo apt install -y pulseaudio
```

## Configuration

### 1. Create Configuration File

```bash
mkdir -p ~/.config
cat > ~/.config/zoomus.conf << 'CONFIG'
[General]
system.audio.type=default
CONFIG
```
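
The `cat >` redirection overwrites any existing `zoomus.conf`. If the file may already hold other settings, a minimal sketch like the following sets only the audio key. The helper name `ensure_zoom_audio_conf` is hypothetical, and it assumes GNU `sed` and that the key appears only under `[General]`.

```bash
# Hypothetical helper: set system.audio.type=default without discarding other settings
ensure_zoom_audio_conf() {
  local conf="${1:-$HOME/.config/zoomus.conf}"
  mkdir -p "$(dirname "$conf")"
  touch "$conf"

  if grep -q '^system\.audio\.type=' "$conf"; then
    # Key exists: overwrite its value (assumes it lives under [General])
    sed -i 's/^system\.audio\.type=.*/system.audio.type=default/' "$conf"
  elif grep -q '^\[General\]' "$conf"; then
    # Section exists without the key: add the key right after the header
    sed -i '/^\[General\]/a system.audio.type=default' "$conf"
  else
    # Neither exists: append a new section, after a newline if the file has content
    if [ -s "$conf" ]; then echo >> "$conf"; fi
    printf '[General]\nsystem.audio.type=default\n' >> "$conf"
  fi
}
```

Call `ensure_zoom_audio_conf` with no argument to update `~/.config/zoomus.conf`. Running it again leaves a single copy of the key.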

### 2. Start PulseAudio (if not running)

```bash
pulseaudio --check || pulseaudio --start
```
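
`pulseaudio --check` reports whether a daemon is running for the current user, not whether a client can connect to it. In startup scripts it may help to wait until `pactl info` succeeds. This is a sketch; the name `wait_for_pulse` and the default of 10 attempts are assumptions.

```bash
# Hypothetical helper: poll until a client can reach the PulseAudio server
wait_for_pulse() {
  local attempts="${1:-10}"  # assumed default: 10 tries, one second apart
  while [ "$attempts" -gt 0 ]; do
    if pactl info > /dev/null 2>&1; then
      return 0
    fi
    attempts=$((attempts - 1))
    sleep 1
  done
  echo "PulseAudio is not accepting connections" >&2
  return 1
}
```

Run it before launching the SDK application, for example `wait_for_pulse && ./your_app` (where `your_app` is a placeholder).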

## Docker/Headless Setup

Docker containers and headless machines usually have no audio hardware, so create virtual devices in PulseAudio:

```bash
# Install PulseAudio
apt-get update && apt-get install -y pulseaudio

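# Start the daemon first (pactl needs a running server) and keep it alive when idle
pulseaudio --start --exit-idle-time=-1

# Create virtual devices
pactl load-module module-null-sink sink_name=virtual_speaker
pactl load-module module-null-source source_name=virtual_mic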

# Configure Zoom
mkdir -p ~/.config
echo "[General]" > ~/.config/zoomus.conf
echo "system.audio.type=default" >> ~/.config/zoomus.conf
```
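
Modules loaded with `pactl load-module` last only as long as the daemon, so in Docker these steps belong at container start rather than in a build step. A minimal sketch for an entrypoint script follows. The name `setup_virtual_audio` is hypothetical, and selecting the virtual devices as defaults is an assumption about what the application needs.

```bash
# Hypothetical entrypoint helper: start PulseAudio and create the virtual devices once
setup_virtual_audio() {
  # Start the daemon if needed; -1 disables exit-on-idle
  pulseaudio --check || pulseaudio --start --exit-idle-time=-1 || return 1

  # Column 2 of the tab-separated short listing is the device name
  if ! pactl list sinks short | cut -f2 | grep -qx virtual_speaker; then
    pactl load-module module-null-sink sink_name=virtual_speaker > /dev/null || return 1
  fi
  if ! pactl list sources short | cut -f2 | grep -qx virtual_mic; then
    pactl load-module module-null-source source_name=virtual_mic > /dev/null || return 1
  fi

  # Assumption: the application should use the virtual devices by default
  pactl set-default-sink virtual_speaker || return 1
  pactl set-default-source virtual_mic
}
```

An entrypoint could end with `setup_virtual_audio && exec "$@"`. Checking for each device first avoids loading duplicate modules when the script runs twice.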

**Better Approach**: Use the SDK's virtual audio speaker and mic, set on the session context:

```cpp
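// VirtualSpeaker and VirtualMic are your own classes, implementing
// IZoomVideoSDKVirtualAudioSpeaker and IZoomVideoSDKVirtualAudioMic
session_context.virtualAudioSpeaker = new VirtualSpeaker();
session_context.virtualAudioMic = new VirtualMic();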
```

## Verification

```bash
# Check PulseAudio is running
pulseaudio --check && echo "Running" || echo "Not running"

# List audio devices
pactl list sinks short
pactl list sources short

# Print the config (should contain system.audio.type=default)
cat ~/.config/zoomus.conf
```
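
The same checks can be combined into one pass/fail result for scripts. This is a sketch; the name `verify_audio_setup` is hypothetical.

```bash
# Hypothetical helper: print each failed check and return non-zero if any failed
verify_audio_setup() {
  local conf="${1:-$HOME/.config/zoomus.conf}"
  local failures=0

  if ! pulseaudio --check; then
    echo "FAIL: PulseAudio is not running"; failures=$((failures + 1))
  fi
  if [ -z "$(pactl list sinks short 2>/dev/null)" ]; then
    echo "FAIL: no sinks found"; failures=$((failures + 1))
  fi
  if [ -z "$(pactl list sources short 2>/dev/null)" ]; then
    echo "FAIL: no sources found"; failures=$((failures + 1))
  fi
  # Match the whole line literally
  if ! grep -qxF 'system.audio.type=default' "$conf" 2>/dev/null; then
    echo "FAIL: system.audio.type=default missing from $conf"; failures=$((failures + 1))
  fi

  [ "$failures" -eq 0 ]
}
```

For example: `verify_audio_setup && echo "Audio setup OK"`.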

## Common Issues

### Issue: PulseAudio not starting

```bash
# Kill existing instance
pulseaudio --kill

# Start fresh
pulseaudio --start

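# Check status (--check reports through its exit code, so print the result)
pulseaudio --check && echo "Running" || echo "Not running"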
```
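
If the restart still fails, the daemon's own log usually says why. A minimal sketch that repeats the kill/start/check sequence with logging enabled follows; the name `restart_pulse` and the log path are assumptions.

```bash
# Hypothetical helper: restart PulseAudio and show its log if startup fails
restart_pulse() {
  local log="${1:-/tmp/pulseaudio.log}"  # assumed log location

  # --kill fails when no daemon is running, which is fine here
  pulseaudio --kill 2>/dev/null || true

  if pulseaudio --start -v --log-target="file:$log" && pulseaudio --check; then
    echo "Running"
  else
    echo "Not running; log follows" >&2
    if [ -f "$log" ]; then cat "$log" >&2; fi
    return 1
  fi
}
```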

### Issue: Permission denied

```bash
# Add the current user to the audio group
sudo usermod -aG audio "$USER"

# Log out and log in again for the group change to take effect
```
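
To tell whether the new group is active yet, compare the groups of the current session (`id -nG`) with those recorded for the user (`id -nG <user>`). This is a sketch; the name `audio_group_status` and its output strings are hypothetical.

```bash
# Hypothetical helper: report whether audio group membership is in effect
audio_group_status() {
  if id -nG | tr ' ' '\n' | grep -qx audio; then
    echo "active"   # this session already has the group
  elif id -nG "$(id -un)" | tr ' ' '\n' | grep -qx audio; then
    echo "pending"  # recorded for the user, but a new login is needed
  else
    echo "missing"  # the user is not in the audio group
  fi
}
```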

### Issue: No audio in Docker

**Solution**: Use the SDK's virtual audio devices (`virtualAudioSpeaker` and `virtualAudioMic` on the session context) instead of system audio.
