# Qt5 Dependencies Setup

## Critical: Use Bundled Qt5, NOT System Qt5

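**IMPORTANT**: The Zoom Video SDK requires **the specific Qt5 libraries bundled with the SDK**. Do NOT install system Qt5 as a substitute: a different Qt5 build can lack the symbol versions the SDK expects (for example `Qt_5.15`).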

## Setup Steps

### 1. Extract SDK

```bash
tar -xf zoom-video-sdk-linux_x86_64.tar.xz
cd zoom-video-sdk-linux_x86_64
```

### 2. Copy Qt5 Libraries

```bash
# The bundled Qt5 libraries ship in the SDK samples directory
mkdir -p lib/zoom_video_sdk
cp -r samples/qt_libs/Qt/lib/* lib/zoom_video_sdk/
```
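
If the source path does not exist in your extracted archive, a search can show where the Qt5 libraries actually live. This is a minimal sketch that assumes the bundle contains `libQt5Core`; the helper name `find_qt_lib_dirs` is hypothetical.

```bash
# Hypothetical helper: print each directory under $1 that contains libQt5Core.
# Assumption: every usable Qt5 bundle includes a libQt5Core.so* file.
find_qt_lib_dirs() {
    find "$1" -name 'libQt5Core.so*' -exec dirname {} \; | sort -u
}
```

Run `find_qt_lib_dirs .` from the extracted SDK root and copy from the directory it reports.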

### 3. Create Symlinks

```bash
cd lib/zoom_video_sdk

# Create unversioned symlinks
for lib in libQt5*.so.5; do
    ln -sf $lib ${lib%.5}
done

# Verify
ls -la libQt5*.so
```

The output should include entries like these (permission, size, and date columns omitted):
```
libQt5Core.so -> libQt5Core.so.5
libQt5Core.so.5
libQt5Gui.so -> libQt5Gui.so.5
libQt5Gui.so.5
...
```
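
The linker resolves `-lQt5Core` by looking for the unversioned name `libQt5Core.so`, so each versioned library needs a working link. The same check can be scripted, for example in CI. This is a minimal sketch; the helper name `check_qt_symlinks` and its output format are assumptions.

```bash
# Hypothetical helper: report whether each libQt5*.so.5 in $1 has a working
# unversioned symlink. Returns non-zero if a link or the libraries are missing.
check_qt_symlinks() {
    found=0
    rc=0
    for lib in "$1"/libQt5*.so.5; do
        [ -e "$lib" ] || continue  # skip an unmatched glob or a dangling file
        found=1
        link="${lib%.5}"
        # -L: is a symlink; -e: its target exists
        if [ -L "$link" ] && [ -e "$link" ]; then
            echo "ok: $(basename "$link")"
        else
            echo "missing: $(basename "$link")"
            rc=1
        fi
    done
    if [ "$found" -eq 0 ]; then
        echo "no libQt5*.so.5 files in $1" >&2
        return 1
    fi
    return "$rc"
}
```

Usage from inside `lib/zoom_video_sdk`: `check_qt_symlinks .`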

### 4. Set Library Path

```bash
export LD_LIBRARY_PATH=$LD_LIBRARY_PATH:/path/to/lib/zoom_video_sdk
```
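
An exported `LD_LIBRARY_PATH` applies to every program started from that shell, including unrelated Qt applications. One way to limit it to a single process is a small wrapper. This is a minimal sketch; the helper name `run_with_sdk_libs` and the binary name `my_app` are hypothetical.

```bash
# Hypothetical helper: run a command with the SDK lib directory searched first.
# $1 is the SDK lib directory; the remaining arguments are the command to run.
run_with_sdk_libs() {
    sdk_lib_dir="$1"
    shift
    # ${VAR:+...} adds the colon only when the variable is non-empty, because
    # an empty entry would make the loader search the current directory.
    env LD_LIBRARY_PATH="$sdk_lib_dir${LD_LIBRARY_PATH:+:$LD_LIBRARY_PATH}" "$@"
}
```

Usage: `run_with_sdk_libs /path/to/lib/zoom_video_sdk ./my_app`. The calling shell's environment is left unchanged.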

## CMakeLists.txt Configuration

```cmake
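# Add the SDK libraries to the linker search path.
# Call this BEFORE add_executable(): it only affects targets created after it.
link_directories(${CMAKE_SOURCE_DIR}/lib/zoom_video_sdk)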

target_link_libraries(${PROJECT_NAME}
    videosdk
    Qt5Core Qt5Gui Qt5Network Qt5Qml Qt5Quick
)

# Set RPATH so the binary finds the SDK libraries at run time
set_target_properties(${PROJECT_NAME} PROPERTIES
    BUILD_RPATH "${CMAKE_SOURCE_DIR}/lib/zoom_video_sdk"
    INSTALL_RPATH "${CMAKE_SOURCE_DIR}/lib/zoom_video_sdk"
)
```
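
After building, it is worth confirming that the path was embedded in the binary. This is a minimal sketch that filters the output of `readelf -d` from GNU binutils; the helper name `extract_rpath` and the binary path `build/my_app` are hypothetical.

```bash
# Hypothetical helper: read `readelf -d` output on stdin and print the tag
# (RPATH or RUNPATH) followed by the embedded search path.
extract_rpath() {
    sed -n -E 's/.*\((RPATH|RUNPATH)\).*\[(.*)\].*/\1 \2/p'
}
```

Usage: `readelf -d build/my_app | extract_rpath`. The tag matters with the glibc loader: `RPATH` is searched before `LD_LIBRARY_PATH`, while `RUNPATH` is searched after it and applies only to the binary's direct dependencies. If you need the `RPATH` behavior, the GNU linker option `--disable-new-dtags` selects it.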

## Required Qt5 Libraries

- libQt5Core.so.5
- libQt5Gui.so.5
- libQt5Network.so.5
- libQt5Qml.so.5
- libQt5Quick.so.5
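
The list above can be turned into a preflight check before building. This is a minimal sketch; the helper name `check_required_qt_libs` is hypothetical, and it checks only these five files, not any libraries they depend on.

```bash
# Hypothetical helper: print each required Qt5 library missing from $1.
# Returns zero only when all five are present.
check_required_qt_libs() {
    missing=0
    for name in Core Gui Network Qml Quick; do
        if [ ! -e "$1/libQt5${name}.so.5" ]; then
            echo "missing: libQt5${name}.so.5"
            missing=$((missing + 1))
        fi
    done
    [ "$missing" -eq 0 ]
}
```

Usage: `check_required_qt_libs lib/zoom_video_sdk`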

## Common Issues

### Issue: "libQt5Core.so.5: cannot open shared object file"

**Solution**:
```bash
# Check library path
echo $LD_LIBRARY_PATH

# Add SDK lib directory
export LD_LIBRARY_PATH=$LD_LIBRARY_PATH:/path/to/lib/zoom_video_sdk

# Or set in CMake RPATH (recommended)
```
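
The loader stops at the first library it cannot find, so the error may hide others. `ldd` lists all of them at once. This is a minimal sketch that assumes the glibc `ldd` format (`name => not found`); the helper name `list_unresolved_libs` and the binary name `my_app` are hypothetical.

```bash
# Hypothetical helper: read `ldd` output on stdin and print the name of
# every library the loader could not resolve.
list_unresolved_libs() {
    awk '/=> not found/ { print $1 }' | sort -u
}
```

Usage: `ldd ./my_app | list_unresolved_libs`. Empty output means every dependency was located.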

### Issue: "version `Qt_5.15' not found"

**Cause**: The dynamic loader picks up a system Qt5 library instead of the SDK's bundled one, and that library lacks the required symbol version.

**Solution**:
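1. Remove any system Qt5 directory from `LD_LIBRARY_PATH`
2. Put the SDK lib directory first in `LD_LIBRARY_PATH` so its Qt5 libraries are found first
3. Point `BUILD_RPATH` and `INSTALL_RPATH` at the SDK lib directory in CMake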
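
To confirm the fix, check where each Qt5 library resolves from. This is a minimal sketch that assumes the glibc `ldd` format, paths without spaces, and an absolute SDK directory with no trailing slash; the helper name `list_foreign_qt_libs` and the binary name `my_app` are hypothetical.

```bash
# Hypothetical helper: read `ldd` output on stdin and print each Qt5 library
# that resolved to a path outside the SDK lib directory given as $1.
list_foreign_qt_libs() {
    awk -v prefix="$1/" '
        # $1 = library name, $2 = "=>", $3 = resolved absolute path
        $1 ~ /^libQt5/ && $2 == "=>" && $3 ~ /^\// && index($3, prefix) != 1 {
            print $1, $3
        }'
}
```

Usage: `ldd ./my_app | list_foreign_qt_libs /path/to/lib/zoom_video_sdk`. Any line printed is a Qt5 library loaded from outside the SDK.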

### Issue: Missing symlinks

**Solution**:
```bash
cd lib/zoom_video_sdk
for lib in libQt5*.so.5; do ln -sf $lib ${lib%.5}; done
```
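
A symlink can also exist but point at a file that was never copied, which fails in the same way as a missing one. This is a minimal sketch for spotting such links, assuming a `find` that supports `-L` and `-maxdepth` (GNU findutils does); the helper name `list_broken_qt_links` is hypothetical.

```bash
# Hypothetical helper: print dangling libQt5* symlinks directly inside $1.
# With -L, find follows links, so -type l matches only links it cannot resolve.
list_broken_qt_links() {
    find -L "$1" -maxdepth 1 -type l -name 'libQt5*' | sort
}
```

Usage from inside `lib/zoom_video_sdk`: `list_broken_qt_links .`. If anything is printed, copy the Qt5 libraries again before recreating the symlinks.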
