# Video SDK macOS 5-Minute Preflight Runbook

Run these checks before starting deep debugging.

## Skill Doc Standard Note

- Skill entrypoint is `SKILL.md`.
- This runbook is an operational convention (recommended), not a required skill file.
- SDK/API names can drift between versions; validate current names against the official docs and the in-repo raw docs (section 8) before release.

## 1) Confirm Integration Surface

- Confirm this is a Video SDK custom session flow for macOS (not Meeting SDK).
- Verify that UI and app state are driven by session events, not meeting semantics.
- If the SDK is accessed through a wrapper platform, check that state stays synchronized across the JS/native bridge.

## 2) Confirm Required Credentials

- Video SDK app credentials (SDK Key/Secret) are stored server-side only.
- The session JWT is generated by the backend.
- Session fields (`sessionName`, `userName`, role type) are resolved before join.
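
A minimal backend sketch of token issuance that keeps the SDK Secret off the client. The helper name `build_session_jwt` is hypothetical. HS256 signing, the claim names (`app_key`, `tpc`, `role_type`, `version`), the role values, and the one-hour lifetime are assumptions to validate against the official docs.

```python
import base64
import hashlib
import hmac
import json
import time


def _b64url(data):
    # JWT segments use base64url encoding without padding.
    return base64.urlsafe_b64encode(data).rstrip(b"=").decode("ascii")


def build_session_jwt(sdk_key, sdk_secret, session_name, role_type, ttl_s=3600, now=None):
    """Hypothetical backend helper that signs a session token with HS256."""
    if not session_name:
        raise ValueError("sessionName must be resolved before issuing a token")
    if role_type not in (0, 1):  # Assumption: 0 = participant, 1 = host.
        raise ValueError("unknown role type")

    iat = int(time.time()) if now is None else now
    header = {"alg": "HS256", "typ": "JWT"}
    # Assumption: claim names below match the current Video SDK token format.
    claims = {
        "app_key": sdk_key,
        "tpc": session_name,
        "role_type": role_type,
        "version": 1,
        "iat": iat,
        "exp": iat + ttl_s,
    }
    signing_input = ".".join(
        _b64url(json.dumps(part, separators=(",", ":")).encode("utf-8"))
        for part in (header, claims)
    )
    # The secret is used only to sign; it never appears in the token.
    signature = hmac.new(
        sdk_secret.encode("utf-8"), signing_input.encode("ascii"), hashlib.sha256
    ).digest()
    return f"{signing_input}.{_b64url(signature)}"
```

The macOS client receives only the returned string, and it should join with the same `sessionName` the token was issued for.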

## 3) Confirm Lifecycle Order

1. Initialize the SDK client/context and register event listeners.
2. Fetch a session token generated by the backend.
3. Join the session and establish media streams.
4. Handle participant, media, and control events while the session is active.
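
One way to check this order is to log each step as the app performs it and scan the log for the first step that ran too early. A minimal sketch: the step labels and `first_order_violation` are hypothetical names, not SDK identifiers.

```python
# Hypothetical log labels that mirror the lifecycle order (not SDK names).
EXPECTED_ORDER = [
    "init_sdk",
    "register_listeners",
    "fetch_token",
    "join_session",
    "start_media",
]


def first_order_violation(observed):
    """Return a message for the first step missing a prerequisite, else None."""
    done = set()
    for step in observed:
        if step not in EXPECTED_ORDER:
            continue  # Ignore in-session events and unrelated log entries.
        prerequisites = EXPECTED_ORDER[: EXPECTED_ORDER.index(step)]
        missing = [name for name in prerequisites if name not in done]
        if missing:
            return f"{step} ran before {missing[0]}"
        done.add(step)
    return None


log = ["init_sdk", "fetch_token", "join_session", "register_listeners"]
print(first_order_violation(log))  # fetch_token ran before register_listeners
```

Registering listeners before joining matters because events fired during the join would otherwise have no handler.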

## 4) Confirm Event/State Handling

- Key participant state by user ID and session ID.
- Reconcile local state on every subscribe/unsubscribe transition for video, audio, and share streams.
- Handle reconnect and device-change events as explicit state transitions, not edge cases.
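
These rules can be sketched as a small state reducer fed by SDK callbacks. The `SessionState` class, event types, and field names are hypothetical, and treating every subscription as unconfirmed after a reconnect is an assumed, conservative policy.

```python
from dataclasses import dataclass, field


@dataclass
class SessionState:
    """Hypothetical app-side state; event shapes are illustrative only."""

    streams: dict = field(default_factory=dict)  # (session, user) -> confirmed streams
    pending: dict = field(default_factory=dict)  # (session, user) -> streams to restore
    devices: dict = field(default_factory=dict)  # device kind -> device ID

    def apply(self, event):
        kind = event["type"]
        if kind == "reconnecting":
            # Assumption: subscriptions must be confirmed again after a reconnect.
            for key, names in self.streams.items():
                self.pending.setdefault(key, set()).update(names)
            self.streams = {}
        elif kind == "device_changed":
            self.devices[event["device_kind"]] = event["device_id"]
        elif kind in ("subscribe", "unsubscribe", "user_left"):
            key = (event["session_id"], event["user_id"])
            if kind == "user_left":
                self.streams.pop(key, None)
                self.pending.pop(key, None)
                return
            stream = event["stream"]  # "video", "audio", or "share"
            # Either transition settles the stream, so it is no longer pending.
            self.pending.get(key, set()).discard(stream)
            if kind == "subscribe":
                self.streams.setdefault(key, set()).add(stream)
            else:
                self.streams.get(key, set()).discard(stream)
        else:
            raise ValueError(f"unhandled event type: {kind}")
```

Sets make duplicate callbacks harmless, and any stream left in `pending` after a reconnect is one that was never restored.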

## 5) Confirm Cleanup + Upgrade Posture

- Leave or end the session, then release helper and client resources.
- Remove listeners to avoid duplicate callbacks on rejoin.
- Re-check SDK version compatibility before deploying an update.
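
A minimal sketch of pairing every listener registration with its removal so a rejoin starts clean. `FakeClient`, `SessionScope`, and their methods are hypothetical stand-ins, not the SDK's API.

```python
from contextlib import ExitStack


class FakeClient:
    """Hypothetical stand-in for an SDK client that dispatches events."""

    def __init__(self):
        self.listeners = []

    def add_listener(self, callback):
        self.listeners.append(callback)

    def remove_listener(self, callback):
        self.listeners.remove(callback)

    def emit(self, event):
        for callback in list(self.listeners):
            callback(event)


class SessionScope:
    """Hypothetical helper that records one cleanup action per registration."""

    def __init__(self, client):
        self._client = client
        self._cleanup = ExitStack()

    def listen(self, callback):
        self._client.add_listener(callback)
        self._cleanup.callback(self._client.remove_listener, callback)

    def close(self):
        # Runs cleanups in reverse order; a second call is a no-op.
        self._cleanup.close()


client, received = FakeClient(), []
first = SessionScope(client)
first.listen(received.append)
first.close()  # Leave: the listener is removed.
second = SessionScope(client)
second.listen(received.append)  # Rejoin: exactly one listener is registered.
client.emit("user_joined")
print(received)  # ['user_joined']
```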

## 6) Quick Probes

- Token issuance and join succeed end-to-end at least once.
- Audio/video publish and subscribe operations complete and fire the expected callbacks.
- Leave/rejoin works without leaking listeners or stream state.
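
The leave/rejoin probe can be automated by comparing resource counts after each cycle with a baseline taken before the first join. A sketch, assuming the app exposes hypothetical `join`, `leave`, and `snapshot` hooks and that `leave` returns only after cleanup finishes.

```python
def probe_rejoin(join, leave, snapshot, cycles=3):
    """Return (cycle, resource, delta) for each count that drifts from baseline.

    All three hooks are hypothetical; snapshot() returns a dict of counts.
    """
    baseline = dict(snapshot())
    leaks = []
    for cycle in range(1, cycles + 1):
        join()
        leave()  # Assumption: cleanup is complete when this returns.
        for name, count in snapshot().items():
            delta = count - baseline.get(name, 0)
            if delta != 0:
                leaks.append((cycle, name, delta))
    return leaks


# Simulated app that releases streams but forgets to remove its listener.
counts = {"listeners": 0, "streams": 0}


def fake_join():
    counts["listeners"] += 1
    counts["streams"] += 1


def fake_leave():
    counts["streams"] -= 1


result = probe_rejoin(fake_join, fake_leave, lambda: counts, cycles=2)
print(result)  # [(1, 'listeners', 1), (2, 'listeners', 2)]
```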

## 7) Fast Decision Tree

- Join fails immediately -> invalid/expired token or session field mismatch.
- Media state stuck -> listener binding/order issue or permission/device problem.
- Inconsistent behavior after update -> wrapper/native SDK version mismatch.
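
For an immediate join failure, decoding the token payload can separate a malformed or expired token from a session field mismatch. A minimal sketch: `diagnose_token` is a hypothetical helper, and it assumes the session name is carried in a `tpc` claim. It does not verify the signature, so a clean result does not prove the token is valid.

```python
import base64
import json
import time


def diagnose_token(token, session_name, now=None):
    """Hypothetical helper: list likely join problems (no signature check)."""
    parts = token.split(".")
    if len(parts) != 3:
        return ["malformed token"]
    payload = parts[1] + "=" * (-len(parts[1]) % 4)  # Restore base64 padding.
    try:
        claims = json.loads(base64.urlsafe_b64decode(payload))
    except ValueError:  # Covers base64, Unicode, and JSON decoding errors.
        return ["malformed token"]
    if not isinstance(claims, dict):
        return ["malformed token"]

    now = time.time() if now is None else now
    problems = []
    exp = claims.get("exp")
    if not isinstance(exp, (int, float)):
        problems.append("missing exp claim")
    elif exp <= now:
        problems.append("token expired")
    # Assumption: the session name is stored in the "tpc" claim.
    if claims.get("tpc") != session_name:
        problems.append("session name mismatch")
    return problems
```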

## 8) Source Checkpoints

### Official docs

- https://developers.zoom.us/docs/video-sdk/macos/
- https://marketplacefront.zoom.us/sdk/custom/macos/annotated.html

### Raw docs in repo

- `tools/zoom-crawler/raw-docs/developers.zoom.us/docs/video-sdk/macos/`
- `tools/zoom-crawler/raw-docs/marketplacefront.zoom.us/sdk/video-sdk/macos/`
