---
name: zoom-video-sdk-macos
description: |
  Zoom Video SDK for macOS native desktop apps. Use when building custom macOS video sessions
  with native UI control, tokenized join, and desktop-oriented media/device workflows.
user-invocable: false
triggers:
  - "video sdk macos"
  - "zoom video mac"
  - "macos custom video"
  - "mac desktop video sdk"
  - "video sdk cocoa"
---

# Zoom Video SDK (macOS)

Use this skill when building a native macOS desktop app that runs custom video sessions with its own UI, tokenized join, and desktop media and device handling.
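
The tokenized join named in this skill's description can be sketched from the backend side. This is a minimal sketch, assuming the join token is an HS256-signed JWT. The claim names (`app_key`, `tpc`, `role_type`, `version`), the role values, and the two-hour lifetime are assumptions to verify against the Zoom docs. The helper `make_session_token` and its parameters are hypothetical and are not part of the SDK.

```python
import base64
import hashlib
import hmac
import json
import time


def _b64url(data: bytes) -> str:
    """Base64url-encode without padding, as JWT segments require."""
    return base64.urlsafe_b64encode(data).rstrip(b"=").decode("ascii")


# Hypothetical helper, not an SDK function.
def make_session_token(sdk_key, sdk_secret, session_name,
                       role_type=0, ttl_seconds=7200, now=None):
    """Build an HS256-signed JWT for joining one named session."""
    issued_at = int(time.time()) if now is None else now
    header = {"alg": "HS256", "typ": "JWT"}
    # Assumption: claim names and values below; verify them in the Zoom docs.
    payload = {
        "app_key": sdk_key,
        "tpc": session_name,     # assumed to match the session the app joins
        "role_type": role_type,  # assumed: 1 = host, 0 = participant
        "version": 1,
        "iat": issued_at,
        "exp": issued_at + ttl_seconds,
    }
    # The signing input is the encoded header and payload joined by a dot.
    signing_input = ".".join(
        _b64url(json.dumps(part, separators=(",", ":")).encode("utf-8"))
        for part in (header, payload)
    )
    signature = hmac.new(
        sdk_secret.encode("utf-8"),
        signing_input.encode("ascii"),
        hashlib.sha256,
    ).digest()
    return f"{signing_input}.{_b64url(signature)}"


# Placeholder credentials for illustration only.
token = make_session_token("demo-key", "demo-secret", "demo-session", role_type=1)
```

Signing on a server keeps the secret out of the shipped macOS binary, so the app only ever holds a short-lived token.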

## Start Here

1. [macos.md](macos.md)
2. [concepts/lifecycle-workflow.md](concepts/lifecycle-workflow.md)
3. [concepts/architecture.md](concepts/architecture.md)
4. [examples/session-join-pattern.md](examples/session-join-pattern.md)
5. [scenarios/high-level-scenarios.md](scenarios/high-level-scenarios.md)
6. [references/macos-reference-map.md](references/macos-reference-map.md)
7. [references/environment-variables.md](references/environment-variables.md)
8. [references/versioning-and-compatibility.md](references/versioning-and-compatibility.md)
9. [troubleshooting/common-issues.md](troubleshooting/common-issues.md)

## Key Sources

- Docs: https://developers.zoom.us/docs/video-sdk/macos/
- API reference: https://marketplacefront.zoom.us/sdk/custom/macos/annotated.html
- Broader guide: [../SKILL.md](../SKILL.md)

## Operations

- [RUNBOOK.md](RUNBOOK.md) - 5-minute preflight and debugging checklist.
