# macOS Architecture Concept

```mermaid
flowchart LR
  UI[AppKit/SwiftUI Views] --> Coord[Session Coordinator]
  Coord --> SDK[Zoom Video SDK macOS]
  Coord --> TokenAPI[Token API]
  SDK --> Events[Delegate/Event Stream]
  Events --> Coord
  Coord --> Render[View/Window Render State]
```
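
The diagram can be sketched as a coordinator that owns every call to the SDK and the token API, and publishes render state for the views. This is a minimal sketch: `VideoSessionClient`, `TokenProvider`, `SessionEvent`, `RenderState`, and their members are hypothetical app-level names, not Zoom Video SDK APIs. It assumes an adapter maps the SDK's delegate callbacks onto `SessionEvent` and that all callbacks arrive on the main thread.

```swift
// Hypothetical app-level events; an adapter would translate SDK delegate callbacks into these.
enum SessionEvent {
    case joined
    case userJoined(String)
    case userLeft(String)
    case left
}

// Hypothetical wrapper around the SDK (not a Zoom API).
protocol VideoSessionClient: AnyObject {
    var onEvent: ((SessionEvent) -> Void)? { get set }
    func join(sessionName: String, token: String)
    func leave()
}

// Hypothetical client for the app's token API.
protocol TokenProvider {
    func fetchToken(sessionName: String, completion: @escaping (Result<String, Error>) -> Void)
}

// What views and windows draw; it holds no SDK objects.
struct RenderState: Equatable {
    var isInSession = false
    var participantTiles: [String] = []
    var errorMessage: String?
}

final class SessionCoordinator {
    private let client: VideoSessionClient
    private let tokens: TokenProvider

    // Views subscribe here. Assumption: callbacks already arrive on the main thread.
    var onRender: ((RenderState) -> Void)?
    private(set) var renderState = RenderState() {
        didSet { onRender?(renderState) }
    }

    init(client: VideoSessionClient, tokens: TokenProvider) {
        self.client = client
        self.tokens = tokens
        // Events -> Coord: capture self weakly to avoid a retain cycle with the client.
        client.onEvent = { [weak self] event in self?.handle(event) }
    }

    // UI -> Coord -> Token API, then Coord -> SDK once a token is available.
    func join(sessionName: String) {
        tokens.fetchToken(sessionName: sessionName) { [weak self] result in
            switch result {
            case .success(let token):
                self?.client.join(sessionName: sessionName, token: token)
            case .failure(let error):
                self?.renderState.errorMessage = String(describing: error)
            }
        }
    }

    func leave() {
        client.leave()
    }

    // Coord -> Render: session events are reduced into render state.
    private func handle(_ event: SessionEvent) {
        switch event {
        case .joined:
            renderState.isInSession = true
        case .userJoined(let id):
            if !renderState.participantTiles.contains(id) {
                renderState.participantTiles.append(id)
            }
        case .userLeft(let id):
            renderState.participantTiles.removeAll { $0 == id }
        case .left:
            renderState = RenderState()
        }
    }
}
```

Because the coordinator depends only on protocols, a fake client and token provider can drive it in unit tests without a live session.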

## Design guidance

- Centralize SDK access behind a single coordinator or service boundary so views never call the SDK directly.
- Keep view/window render state separate from transport/session state.
- Model join, share, and leave as explicit state transitions.
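
One way to apply the last two guidelines is a small finite state machine for the session, with render state derived from it rather than stored alongside it. This is a minimal sketch: the `SessionState` and `SessionAction` cases, the transition table, and `ControlState` are assumptions for illustration, not states defined by the Zoom Video SDK.

```swift
// Hypothetical session states; not SDK-defined values.
enum SessionState: Equatable {
    case idle, joining, inSession, sharing, leaving
}

// Hypothetical inputs: user requests plus outcomes reported back by SDK callbacks.
enum SessionAction {
    case requestJoin, joinConfirmed, joinFailed
    case shareStarted, shareStopped
    case requestLeave, leaveConfirmed
}

// Returns the next state, or nil when the action is not allowed in the current state.
func nextState(from state: SessionState, on action: SessionAction) -> SessionState? {
    switch (state, action) {
    case (.idle, .requestJoin):
        return .joining
    case (.joining, .joinConfirmed):
        return .inSession
    case (.joining, .joinFailed):
        return .idle
    case (.inSession, .shareStarted):
        return .sharing
    case (.sharing, .shareStopped):
        return .inSession
    case (.inSession, .requestLeave), (.sharing, .requestLeave):
        return .leaving
    case (.leaving, .leaveConfirmed):
        return .idle
    default:
        return nil
    }
}

// Hypothetical render state, computed from session state so the two cannot drift apart.
struct ControlState: Equatable {
    let canJoin: Bool
    let canShare: Bool
    let canLeave: Bool
    let showsProgress: Bool

    init(session: SessionState) {
        canJoin = session == .idle
        canShare = session == .inSession
        canLeave = session == .inSession || session == .sharing
        showsProgress = session == .joining || session == .leaving
    }
}
```

Returning `nil` for a disallowed pair, such as a second join request while `joining`, lets the coordinator ignore or log it instead of issuing a duplicate SDK call.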
