# macOS Lifecycle Workflow

```mermaid
flowchart TD
  A[Fetch token] --> B[Initialize SDK]
  B --> C[Attach delegates]
  C --> D[Join session]
  D --> E[Start camera/mic/share]
  E --> F[Process participant and media events]
  F --> G[Leave session]
  G --> H[Clean up windows and SDK resources]
```
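
The flowchart is a strictly linear sequence, so one way to catch out-of-order calls early is a small guard that allows only the next stage. This is a minimal, SDK-independent sketch in Python that models the ordering only. `Stage`, `Lifecycle`, and the extra `IDLE` starting stage are hypothetical names for illustration, not part of the SDK.

```python
from enum import IntEnum


class Stage(IntEnum):
    """Hypothetical stages: one per flowchart node, plus an assumed IDLE start."""

    IDLE = 0
    FETCH_TOKEN = 1
    INITIALIZE_SDK = 2
    ATTACH_DELEGATES = 3
    JOIN_SESSION = 4
    START_MEDIA = 5
    PROCESS_EVENTS = 6
    LEAVE_SESSION = 7
    CLEAN_UP = 8


class Lifecycle:
    """Hypothetical guard that permits only the arrows drawn in the flowchart."""

    def __init__(self) -> None:
        self.stage = Stage.IDLE

    def advance(self, target: Stage) -> None:
        # Each arrow moves exactly one stage forward; reject skips and repeats.
        if target != self.stage + 1:
            raise RuntimeError(
                f"cannot move from {self.stage.name} to {target.name}"
            )
        self.stage = target


lifecycle = Lifecycle()
lifecycle.advance(Stage.FETCH_TOKEN)
lifecycle.advance(Stage.INITIALIZE_SDK)

try:
    # Skips ATTACH_DELEGATES, so the guard rejects it and the stage is unchanged.
    lifecycle.advance(Stage.JOIN_SESSION)
except RuntimeError as error:
    print(error)  # cannot move from INITIALIZE_SDK to JOIN_SESSION
```

The sketch covers only the success path. An app would likely also allow early exits, such as moving from a failed join directly to cleanup.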

## Operational sequence

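1. Request a token from the backend.
2. Initialize the SDK and attach the delegate/event bridge before joining, so the join confirmation is not missed.
3. Join the session with the token and the user's identity.
4. Start media (camera, microphone, share) only after the join is confirmed.
5. Handle remote participant and media updates, and keep views in sync with them.
6. On leave, stop media and release windows and SDK resources.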
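
The steps above can be sketched as a coordinator that starts media from the join callback rather than right after the join call, and that releases resources even if stopping media fails. This is a minimal sketch in Python under stated assumptions: `FakeSdk`, `SessionCoordinator`, `fetch_token`, and every method and callback name are hypothetical stand-ins, not the SDK's actual API.

```python
from typing import Callable, Dict, List


class FakeSdk:
    """Hypothetical stand-in for the SDK; it only records the order of calls."""

    def __init__(self) -> None:
        self.calls: List[str] = []

    def initialize(self) -> None:
        self.calls.append("initialize")

    def set_delegate(self, delegate: object) -> None:
        self.calls.append("set_delegate")

    def join(self, token: str, user_name: str) -> None:
        self.calls.append("join")

    def start_media(self) -> None:
        self.calls.append("start_media")

    def stop_media(self) -> None:
        self.calls.append("stop_media")

    def leave(self) -> None:
        self.calls.append("leave")

    def cleanup(self) -> None:
        self.calls.append("cleanup")


class SessionCoordinator:
    """Hypothetical coordinator that also acts as the delegate/event bridge."""

    def __init__(self, sdk: FakeSdk, fetch_token: Callable[[], str]) -> None:
        self.sdk = sdk
        self.fetch_token = fetch_token  # hypothetical backend call
        self.media_started = False
        self.views: Dict[str, str] = {}  # participant id -> placeholder view

    def start(self, user_name: str) -> None:
        token = self.fetch_token()       # step 1
        self.sdk.initialize()            # step 2
        self.sdk.set_delegate(self)      # step 2: attached before joining
        self.sdk.join(token, user_name)  # step 3: media is not started yet

    def on_join_confirmed(self) -> None:
        # Step 4: start media once, even if the callback fires again.
        if not self.media_started:
            self.sdk.start_media()
            self.media_started = True

    def on_remote_video_started(self, participant_id: str) -> None:
        # Step 5: keep at most one view per remote participant.
        self.views.setdefault(participant_id, f"view:{participant_id}")

    def on_participant_left(self, participant_id: str) -> None:
        # Step 5: drop the view; unknown ids are ignored.
        self.views.pop(participant_id, None)

    def leave(self) -> None:
        # Step 6: views and SDK resources are released even if a call raises.
        try:
            if self.media_started:
                self.sdk.stop_media()
                self.media_started = False
            self.sdk.leave()
        finally:
            self.views.clear()
            self.sdk.cleanup()


sdk = FakeSdk()
session = SessionCoordinator(sdk, fetch_token=lambda: "placeholder-token")
session.start("example-user")
session.on_join_confirmed()  # called by hand here to simulate the SDK event
session.on_remote_video_started("participant-1")
session.leave()
print(sdk.calls)
# ['initialize', 'set_delegate', 'join', 'start_media', 'stop_media', 'leave', 'cleanup']
```

Keeping the media start inside the callback means a join that is never confirmed never turns on the camera or microphone.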
