# macOS Session Join Pattern

```swift
func joinSession(sessionName: String, userName: String) async throws {
  let token = try await tokenService.fetchVideoToken(sessionName: sessionName, userName: userName)

  try videoSDK.initialize(with: initParams)
  videoSDK.delegate = self

  try videoSDK.joinSession(
    sessionName: sessionName,
    userName: userName,
    token: token
  )

  try videoSDK.videoHelper.startVideo()
  try videoSDK.audioHelper.startAudio()
}
```

## Notes

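- Drive media start/stop from session callbacks: start video and audio once the join is confirmed, and stop them when the session ends.
- Handle desktop device switching (camera, microphone, speaker) and permission denials without failing the whole session; for example, a denied camera should still let the user join with audio.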
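
The notes above can be sketched as a small coordinator that starts and stops media only in response to session events and records each failure separately. This is a minimal sketch under stated assumptions: `MediaKind`, `MediaError`, `MediaControlling`, `SessionEvent`, `MediaCoordinator`, and `StubMedia` are hypothetical names, not SDK types, and restarting a stream on a device change is an assumed strategy (the SDK may offer its own device selection calls).

```swift
// All types below are hypothetical illustrations, not Zoom Video SDK API.

enum MediaKind: CaseIterable { case video, audio }

enum MediaError: Error { case permissionDenied }

/// Assumed adapter around the SDK's video and audio helpers.
protocol MediaControlling: AnyObject {
  func start(_ kind: MediaKind) throws
  func stop(_ kind: MediaKind)
}

/// Events the delegate would forward from SDK callbacks.
enum SessionEvent {
  case joined
  case left
  case deviceChanged(MediaKind)
}

final class MediaCoordinator {
  private let media: MediaControlling
  private(set) var active: Set<MediaKind> = []
  private(set) var failures: [MediaKind: Error] = [:]

  init(media: MediaControlling) { self.media = media }

  func handle(_ event: SessionEvent) {
    switch event {
    case .joined:
      // Start each kind independently so one denial does not block the other.
      for kind in MediaKind.allCases { start(kind) }
    case .left:
      for kind in active { media.stop(kind) }
      active.removeAll()
      failures.removeAll()
    case .deviceChanged(let kind):
      // Only act on media that is running or that failed to start earlier.
      guard active.contains(kind) || failures[kind] != nil else { return }
      if active.remove(kind) != nil { media.stop(kind) }
      start(kind)
    }
  }

  private func start(_ kind: MediaKind) {
    guard !active.contains(kind) else { return }
    do {
      try media.start(kind)
      active.insert(kind)
      failures[kind] = nil
    } catch {
      // Keep the error so the UI can explain what is unavailable.
      failures[kind] = error
    }
  }
}

/// Stand-in for the SDK that rejects any kind listed in `denied`.
final class StubMedia: MediaControlling {
  var denied: Set<MediaKind> = []
  func start(_ kind: MediaKind) throws {
    if denied.contains(kind) { throw MediaError.permissionDenied }
  }
  func stop(_ kind: MediaKind) {}
}

// Usage: camera access is denied, but the session continues with audio.
let stub = StubMedia()
stub.denied = [.video]
let coordinator = MediaCoordinator(media: stub)
coordinator.handle(.joined)
print(coordinator.active == [.audio]) // prints "true"
```

Hiding the SDK behind a protocol keeps the start/stop rules testable without a live session. Because a device change is ignored unless that media kind is active or has failed, an event that arrives before the join or after leaving does not turn on the camera or microphone.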
