# macOS Video SDK Overview

## What this platform skill is for

- Building custom macOS desktop video experiences
- Handling desktop-specific device, windowing, and video rendering scenarios
- Integrating session controls with native app architectures

## Primary implementation path

1. Backend issues a short-lived Video SDK token.
2. macOS app initializes the SDK and registers its event/delegate bridge.
3. App joins the session with the token and enables media controls.
4. App maps participant and media events to desktop windows/views.
5. App handles leave and shutdown, releasing SDK and view resources on every exit path.
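
The ordering of these steps can be sketched as follows. This is a minimal, platform-neutral model in Python, not the macOS SDK API: `FakeVideoSdk`, `ViewRegistry`, `video_session`, `fetch_token`, and the event names are hypothetical stand-ins, and a real app would use the SDK's own classes and delegate callbacks from Swift or Objective-C.

```python
from contextlib import contextmanager


class FakeVideoSdk:
    """Hypothetical stand-in for the SDK; records calls instead of doing media work."""

    def __init__(self):
        self.calls = []
        self._handler = None

    def initialize(self, handler):
        self._handler = handler  # event/delegate bridge
        self.calls.append("initialize")

    def join(self, session_name, token):
        self.calls.append("join")

    def start_media(self):
        self.calls.append("start_media")

    def leave(self):
        self.calls.append("leave")

    def cleanup(self):
        self._handler = None  # stop forwarding events after shutdown
        self.calls.append("cleanup")

    def emit(self, event, user_id):
        """Simulate an SDK callback."""
        if self._handler is not None:
            self._handler(event, user_id)


class ViewRegistry:
    """Hypothetical map from participants to open windows/views."""

    def __init__(self):
        self.open_views = set()

    def on_event(self, event, user_id):
        # Event names are assumptions, not SDK identifiers.
        if event == "video_started":
            self.open_views.add(user_id)
        elif event in ("video_stopped", "user_left"):
            self.open_views.discard(user_id)

    def close_all(self):
        self.open_views.clear()


@contextmanager
def video_session(sdk, views, fetch_token, session_name):
    token = fetch_token(session_name)  # step 1: token comes from the backend
    sdk.initialize(views.on_event)     # step 2: bridge registered before joining
    try:
        sdk.join(session_name, token)  # step 3
        try:
            sdk.start_media()
            yield                      # step 4: events drive the views
        finally:
            sdk.leave()                # step 5: leave only after a successful join
    finally:
        views.close_all()
        sdk.cleanup()


sdk, views = FakeVideoSdk(), ViewRegistry()
with video_session(sdk, views, lambda name: "placeholder-token", "demo"):
    sdk.emit("video_started", "alice")
    print(sorted(views.open_views))  # ['alice']
```

The nested `finally` blocks keep leave and cleanup in order even when joining or media startup fails.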

## Prerequisites

- Xcode macOS app project with the Video SDK frameworks added
- Backend service that issues Video SDK tokens
- Microphone, camera, and screen recording permissions, plus entitlement checks
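
A minimal sketch of the token backend's signing step, assuming the token is an HS256-signed JWT. The claim names (`app_key`, `tpc`, `role_type`, `version`), the role values, and the one-hour lifetime are assumptions to confirm against the Video SDK docs; `sign_video_sdk_token` and the credentials are hypothetical.

```python
import base64
import hashlib
import hmac
import json
import time


def _b64url(data: bytes) -> str:
    """Base64url-encode without padding, as JWT segments require."""
    return base64.urlsafe_b64encode(data).rstrip(b"=").decode("ascii")


def _segment(obj: dict) -> str:
    """Serialize a dict as compact JSON and encode it as one JWT segment."""
    return _b64url(json.dumps(obj, separators=(",", ":")).encode("utf-8"))


def sign_video_sdk_token(sdk_key, sdk_secret, session_name,
                         role_type=0, ttl_seconds=3600, now=None):
    """Hypothetical backend helper that returns a short-lived HS256 JWT."""
    issued_at = int(time.time()) if now is None else now
    header = {"alg": "HS256", "typ": "JWT"}
    # Assumption: claim names and values below; verify against the official docs.
    payload = {
        "app_key": sdk_key,
        "tpc": session_name,
        "role_type": role_type,  # assumed: 0 = participant, 1 = host
        "version": 1,
        "iat": issued_at,
        "exp": issued_at + ttl_seconds,
    }
    signing_input = f"{_segment(header)}.{_segment(payload)}"
    signature = hmac.new(
        sdk_secret.encode("utf-8"), signing_input.encode("ascii"), hashlib.sha256
    ).digest()
    return f"{signing_input}.{_b64url(signature)}"


# Placeholder credentials for illustration only.
token = sign_video_sdk_token("example-key", "example-secret", "demo-session")
```

Signing on the backend keeps the SDK secret out of the app bundle; the macOS app only ever receives the resulting token.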

## Important notes

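- Track session state explicitly at the app level rather than inferring it from UI state.
- Validate entitlements and privacy prompts on clean machines, since permissions already granted on a development machine can hide missing prompts.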
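
Both notes can be sketched in a few lines: an explicit session state machine, and a preflight check for privacy keys before clean-machine testing. The state names, allowed transitions, and helper names are hypothetical. The Info.plist and entitlement keys are standard macOS camera and microphone keys, but treating them as the full required set is an assumption that depends on the app's sandbox and signing setup.

```python
import plistlib
from enum import Enum, auto


class SessionState(Enum):
    """Hypothetical app-level states; not SDK identifiers."""
    IDLE = auto()
    JOINING = auto()
    IN_SESSION = auto()
    LEAVING = auto()


# Assumed transitions; JOINING -> IDLE covers a failed join.
ALLOWED = {
    SessionState.IDLE: {SessionState.JOINING},
    SessionState.JOINING: {SessionState.IN_SESSION, SessionState.IDLE},
    SessionState.IN_SESSION: {SessionState.LEAVING},
    SessionState.LEAVING: {SessionState.IDLE},
}


def transition(current: SessionState, target: SessionState) -> SessionState:
    """Return the new state, rejecting moves such as a second join."""
    if target not in ALLOWED[current]:
        raise ValueError(f"illegal transition {current.name} -> {target.name}")
    return target


# Assumption: these are the only keys this app needs.
INFO_KEYS = ("NSCameraUsageDescription", "NSMicrophoneUsageDescription")
ENTITLEMENT_KEYS = (
    "com.apple.security.device.camera",
    "com.apple.security.device.audio-input",
)


def missing_keys(plist_bytes: bytes, required) -> list:
    """List required keys that are absent, empty, or false in a plist."""
    data = plistlib.loads(plist_bytes)
    return [key for key in required if not data.get(key)]


# Sample Info.plist content that lacks the microphone description.
info_plist = plistlib.dumps({"NSCameraUsageDescription": "Used for video sessions."})
print(missing_keys(info_plist, INFO_KEYS))  # ['NSMicrophoneUsageDescription']
```

The plist check only catches missing keys, so it does not replace testing the prompts themselves. On a test Mac, `tccutil reset Camera`, `tccutil reset Microphone`, and `tccutil reset ScreenCapture` clear earlier privacy decisions so the first-run flow can be observed again.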

## Source links

- Docs: https://developers.zoom.us/docs/video-sdk/macos/
- API reference: https://marketplacefront.zoom.us/sdk/custom/macos/annotated.html
