# macOS Environment Variables

| Variable | Required | Used for | Where to find |
| --- | --- | --- | --- |
| `ZOOM_VIDEO_SDK_KEY` | Yes | Key half of the Video SDK app credential pair (key + secret) | Zoom Marketplace -> Video SDK app -> App Credentials |
| `ZOOM_VIDEO_SDK_SECRET` | Yes (server only) | Signing the Video SDK token (JWT) on the server | Zoom Marketplace -> Video SDK app -> App Credentials |
| `VIDEO_SDK_TOKEN_ENDPOINT` | Yes | URL the desktop app calls to fetch a token | Your backend deployment config |
| `VIDEO_SDK_SESSION_NAME` | Runtime | Session/topic identifier | Generated by your app workflow |
| `VIDEO_SDK_USER_NAME` | Runtime | Display name in session | Application user profile |
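
The server/desktop split in this table can be checked at startup. This is a minimal Python sketch that fails fast on missing required variables and rejects a desktop environment that contains the secret. The helper names (`require`, `load_server_config`, `load_desktop_config`) are hypothetical, and grouping `ZOOM_VIDEO_SDK_KEY` with the server-side variables is an assumption.

```python
import os
from typing import Dict, Mapping, Optional, Sequence

# Assumption: the key is only read by the backend that signs tokens.
SERVER_VARS = ("ZOOM_VIDEO_SDK_KEY", "ZOOM_VIDEO_SDK_SECRET")
DESKTOP_VARS = ("VIDEO_SDK_TOKEN_ENDPOINT",)


def require(names: Sequence[str], env: Mapping[str, str]) -> Dict[str, str]:
    """Hypothetical helper: return the named values, or raise if any is unset or empty."""
    missing = [name for name in names if not env.get(name)]
    if missing:
        raise RuntimeError("missing required variables: " + ", ".join(missing))
    return {name: env[name] for name in names}


def load_server_config(env: Optional[Mapping[str, str]] = None) -> Dict[str, str]:
    """Hypothetical helper: credentials for the token-signing backend."""
    return require(SERVER_VARS, os.environ if env is None else env)


def load_desktop_config(env: Optional[Mapping[str, str]] = None) -> Dict[str, str]:
    """Hypothetical helper: settings for the desktop app."""
    env = os.environ if env is None else env
    # The secret is server only, so treat its presence here as a misconfiguration.
    if env.get("ZOOM_VIDEO_SDK_SECRET"):
        raise RuntimeError("ZOOM_VIDEO_SDK_SECRET must stay on the server")
    return require(DESKTOP_VARS, env)
```

`VIDEO_SDK_SESSION_NAME` and `VIDEO_SDK_USER_NAME` are left out of the startup check because they come from the app workflow and user profile at runtime.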

## Runtime-only values

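- `VIDEO_SDK_TOKEN` is generated by your server and is short-lived, so the desktop app fetches it from `VIDEO_SDK_TOKEN_ENDPOINT` at runtime instead of storing it in static config.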
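
To show how the key, secret, and session name could combine into a short-lived token, here is a minimal server-side signing sketch using only the Python standard library. It uses the HS256 algorithm, the claim names `app_key`, `tpc`, `role_type`, `version`, `iat` and `exp`, the role values 0 (participant) and 1 (host), and a two-hour lifetime. The function name `sign_video_sdk_token` is hypothetical.

```python
import base64
import hashlib
import hmac
import json
import time
from typing import Optional


def _b64url(data: bytes) -> str:
    """Base64url-encode without padding, as JWT segments require."""
    return base64.urlsafe_b64encode(data).rstrip(b"=").decode("ascii")


def sign_video_sdk_token(
    key: str,                   # ZOOM_VIDEO_SDK_KEY
    secret: str,                # ZOOM_VIDEO_SDK_SECRET (server only)
    session_name: str,          # VIDEO_SDK_SESSION_NAME
    role_type: int = 0,         # 0 = participant, 1 = host
    ttl_seconds: int = 7200,    # two-hour lifetime
    now: Optional[int] = None,  # Injectable clock for testing
) -> str:
    """Hypothetical helper: build an HS256-signed JWT for one session."""
    issued_at = int(time.time()) if now is None else now
    header = {"alg": "HS256", "typ": "JWT"}
    payload = {
        "app_key": key,
        "tpc": session_name,
        "role_type": role_type,
        "version": 1,
        "iat": issued_at,
        "exp": issued_at + ttl_seconds,
    }
    # The signing input is base64url(header) + "." + base64url(payload).
    signing_input = ".".join(
        _b64url(json.dumps(part, separators=(",", ":")).encode("utf-8"))
        for part in (header, payload)
    )
    signature = hmac.new(
        secret.encode("utf-8"), signing_input.encode("ascii"), hashlib.sha256
    ).digest()
    return signing_input + "." + _b64url(signature)
```

The handler behind `VIDEO_SDK_TOKEN_ENDPOINT` would call a function like this and return only the resulting token, so the secret never leaves the server. A maintained JWT library is a reasonable substitute for the hand-rolled encoding.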
