# macOS Reference Map

## Docs anchors

- Integration docs: https://developers.zoom.us/docs/video-sdk/macos/
- API class index: https://marketplacefront.zoom.us/sdk/custom/macos/annotated.html

## API areas to focus on

- Session context and lifecycle
- Video, audio, and share helpers
- Delegate and event callback contracts
- Chat, command channel, and auxiliary helpers

## Crawl summary

- Reference pages crawled: 242
- Docs pages crawled: 21 (20 Markdown files persisted)
