# macOS Versioning and Compatibility

## Package evidence

- SDK package: `zoom-video-sdk-macos-2.5.0.zip`
- Internal version file: `v2.5.0 (75746)`
- Changelog: hosted externally; the package includes only a link to it.
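
A quick way to use this evidence is to confirm that the archive name and the internal version file agree before integrating a download. This is a minimal sketch that parses the two strings listed above. The helper names are hypothetical.

```python
import re


def package_version(name):
    """Hypothetical helper: extract (major, minor, patch) from the archive name."""
    match = re.fullmatch(r"zoom-video-sdk-macos-(\d+)\.(\d+)\.(\d+)\.zip", name)
    if match is None:
        raise ValueError(f"unexpected package name: {name!r}")
    return tuple(int(part) for part in match.groups())


def internal_version(text):
    """Hypothetical helper: extract ((major, minor, patch), parenthesized number) from the version string."""
    match = re.fullmatch(r"v(\d+)\.(\d+)\.(\d+) \((\d+)\)", text.strip())
    if match is None:
        raise ValueError(f"unexpected version string: {text!r}")
    major, minor, patch, number = (int(part) for part in match.groups())
    return (major, minor, patch), number


archive = package_version("zoom-video-sdk-macos-2.5.0.zip")
internal, number = internal_version("v2.5.0 (75746)")
print(archive == internal, number)  # prints: True 75746
```

Integer tuples sort numerically, so `2.10.0` compares as newer than `2.5.0`, which a plain string comparison gets wrong.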

## Compatibility notes

- Keep desktop framework integration and code-signing settings unchanged within a release.
- Revalidate framework linkage and app entitlements after each SDK upgrade.
- Check the reference pages for deprecated APIs before moving to a newer version.
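
One way to revalidate linkage and entitlements is to compare snapshots taken before and after an upgrade. This sketch assumes you saved the `otool -L` output for the app binary and the entitlements as a property list for each build. The helper names, framework names, and sample data are hypothetical, and the entitlement keys are illustrative, not a list of what the SDK requires.

```python
import plistlib


def linked_libraries(otool_output):
    """Hypothetical helper: collect install names from `otool -L` text."""
    # Dependency lines are indented; header lines (the binary path) are not.
    return {
        line.strip().split(" (compatibility")[0]
        for line in otool_output.splitlines()
        if line[:1].isspace() and line.strip()
    }


def entitlement_changes(before, after):
    """Hypothetical helper: map each changed key to (old, new); None means absent."""
    old, new = plistlib.loads(before), plistlib.loads(after)
    return {
        key: (old.get(key), new.get(key))
        for key in sorted(old.keys() | new.keys())
        if old.get(key) != new.get(key)
    }


# Hypothetical sample snapshots, not real tool output.
suffix = " (compatibility version 1.0.0, current version 1.0.0)\n"
links_before = "MyApp:\n\t@rpath/A.framework/A" + suffix
links_after = links_before + "\t@rpath/B.framework/B" + suffix
plist_before = plistlib.dumps({
    "com.apple.security.device.camera": True,
    "com.apple.security.device.audio-input": True,
})
plist_after = plistlib.dumps({"com.apple.security.device.camera": True})

added = linked_libraries(links_after) - linked_libraries(links_before)
changed = entitlement_changes(plist_before, plist_after)
print(added)    # {'@rpath/B.framework/B'}
print(changed)  # {'com.apple.security.device.audio-input': (True, None)}
```

A non-empty result is a prompt for review, since an upgrade can legitimately add a dependency.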

## Contradictions or drift to watch

- Changelog details are hosted externally and the package provides only links, so the linked content can change independently of the package you downloaded.
- Large framework bundles may include unrelated symbols; depend only on the APIs your integration needs.
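
To keep the set of SDK symbols you depend on small, you could check source files against an allowlist. This is a rough text-matching sketch, not a compiler-level analysis. The `ZMVideoSDK` type prefix is an assumption to confirm against the framework headers, and the helper, type names, and sample source are hypothetical.

```python
import re

# Assumption: SDK type names share this prefix; confirm against the headers.
SDK_IDENTIFIER = re.compile(r"\bZMVideoSDK\w*")


def unapproved_symbols(source, allowlist):
    """Hypothetical helper: list prefixed identifiers that are not in the allowlist."""
    return sorted(set(SDK_IDENTIFIER.findall(source)) - set(allowlist))


# Hypothetical type names, used only for illustration.
sample_source = """
let a = ZMVideoSDKExampleA()
let b = ZMVideoSDKExampleB()
"""
unexpected = unapproved_symbols(sample_source, {"ZMVideoSDKExampleA"})
print(unexpected)  # ['ZMVideoSDKExampleB']
```

The match also catches names in comments and strings, and it misses method calls that lack the prefix.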
