# macOS High-Level Scenarios

## 1. Pro desktop collaboration client

- Multi-pane participant layout with advanced controls.
- Desktop-focused UX for sessions with heavy screen sharing.
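
One way to choose panes is sketched here in SDK-independent Python, to be ported to the app's own language. It assumes an active share takes the main pane and participants otherwise fill a near-square grid. `plan_layout` and its return fields are hypothetical, not Video SDK APIs.

```python
import math


def plan_layout(participants, sharer=None):
    """Hypothetical helper: pick a main pane and a tile grid size."""
    count = len(participants)
    if sharer is not None:
        # Assumption: the share fills the main pane, tiles form one row.
        return {"main": sharer, "rows": 1 if count else 0, "cols": count}
    if count == 0:
        return {"main": None, "rows": 0, "cols": 0}
    # Near-square grid: fix the column count, then derive the rows needed.
    cols = math.ceil(math.sqrt(count))
    rows = math.ceil(count / cols)
    return {"main": None, "rows": rows, "cols": cols}
```

Because the plan depends only on session state, it can be recomputed whenever a participant joins or leaves, or a share starts or stops.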

## 2. Broadcast control workstation

- Host dashboard for session moderation and layout control.
- Optional command channels for sending operator commands at runtime.
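
A minimal sketch of an operator command format, assuming the channel carries strings and the receiver can identify the sender. The JSON envelope, the action names, and both functions are hypothetical app-level choices, not part of the SDK.

```python
import json

# Hypothetical action names defined by the app.
ALLOWED_ACTIONS = {"set_layout", "spotlight"}


def encode_command(action, **args):
    """Serialize an allowed operator command to a JSON string."""
    if action not in ALLOWED_ACTIONS:
        raise ValueError(f"unsupported action: {action}")
    return json.dumps({"action": action, "args": args})


def decode_command(payload, sender_id, operator_ids):
    """Return (action, args), or None if the command should be ignored."""
    # Assumption: the app tracks which participants are operators.
    if sender_id not in operator_ids:
        return None
    try:
        message = json.loads(payload)
    except json.JSONDecodeError:
        return None
    if not isinstance(message, dict):
        return None
    action = message.get("action")
    args = message.get("args", {})
    # Reject unknown actions and malformed arguments.
    if not isinstance(action, str) or action not in ALLOWED_ACTIONS:
        return None
    if not isinstance(args, dict):
        return None
    return action, args
```

Validating on the receiving side means a stray or malformed message is dropped instead of changing the broadcast layout.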

## 3. Support command center

- Agent desktop app for high-volume escalation sessions.
- Integration with internal case and ticket panels.
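
One possible way to link tickets to sessions under high volume is a priority queue, sketched here assuming each escalation has a ticket ID, a session name, and a numeric priority where lower means more urgent. `EscalationQueue` and its methods are hypothetical.

```python
import heapq
import itertools


class EscalationQueue:
    """Hypothetical queue pairing tickets with the sessions agents join."""

    def __init__(self):
        self._heap = []
        # Arrival counter keeps equal priorities first-in, first-out.
        self._order = itertools.count()

    def add(self, ticket_id, session_name, priority):
        # Assumption: a lower priority number is more urgent.
        entry = (priority, next(self._order), ticket_id, session_name)
        heapq.heappush(self._heap, entry)

    def next_escalation(self):
        """Return (ticket_id, session_name), or None when the queue is empty."""
        if not self._heap:
            return None
        _, _, ticket_id, session_name = heapq.heappop(self._heap)
        return ticket_id, session_name
```

Returning both values together lets the agent app open the ticket panel and join the matching session in one step.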

## 4. Creative studio review rooms

- High-quality desktop video previews and remote collaboration.
- Role-based controls for speakers, producers, and reviewers.
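
Role-based controls can be sketched as an app-level permission table that the UI checks before enabling a control. The three roles come from this scenario; the action names and the role-to-action mapping are assumptions for illustration.

```python
from enum import Enum


class Role(Enum):
    SPEAKER = "speaker"
    PRODUCER = "producer"
    REVIEWER = "reviewer"


# Hypothetical mapping: adjust the actions to the studio's workflow.
PERMISSIONS = {
    Role.SPEAKER: {"publish_video", "share_screen"},
    Role.PRODUCER: {"publish_video", "share_screen", "set_layout", "mute_others"},
    Role.REVIEWER: {"comment"},
}


def can(role, action):
    """Deny by default: allow only actions listed for the role."""
    return action in PERMISSIONS.get(role, set())
```

A client-side table like this only shapes the UI, so sensitive actions likely need a matching check wherever roles are assigned.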

## 5. Internal operations and runbooks

- Controlled sessions for incident response and executive communications.
- Detailed telemetry integrated with recovery procedures.
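
A minimal sketch of tying recovery to telemetry, assuming capped exponential backoff as the retry policy. `join` and `record` are hypothetical callbacks supplied by the app, and the event names and timing defaults are illustrative.

```python
import time


def rejoin_with_backoff(join, record, attempts=5, base=1.0, cap=30.0,
                        sleep=time.sleep):
    """Retry join() with capped exponential backoff, recording each outcome."""
    for attempt in range(1, attempts + 1):
        # Assumption: join() blocks and returns True on success.
        if join():
            record({"event": "rejoin_succeeded", "attempt": attempt})
            return True
        record({"event": "rejoin_failed", "attempt": attempt})
        if attempt < attempts:
            # The delay doubles after each failure, up to the cap.
            sleep(min(cap, base * 2 ** (attempt - 1)))
    record({"event": "rejoin_exhausted", "attempt": attempts})
    return False
```

A final `rejoin_exhausted` event gives the runbook a clear point at which to hand off to manual recovery.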
