# macOS Common Issues

## Session join fails

- Verify that the session token is well-formed, correctly signed, and not expired.
- Confirm that the app and the backend that signs the token use the same Video SDK credentials.
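
Both checks can be scripted on the backend. This is a minimal sketch, assuming the token is an HS256-signed JWT with an `exp` claim and the SDK key in an `app_key` claim; confirm those claim names against the Video SDK docs. `sign_token` and `check_token` are hypothetical helpers, not SDK functions.

```python
import base64
import hashlib
import hmac
import json
import time
from typing import Optional


def b64url_encode(raw: bytes) -> str:
    # JWT segments use URL-safe base64 without padding.
    return base64.urlsafe_b64encode(raw).rstrip(b"=").decode("ascii")


def b64url_decode(segment: str) -> bytes:
    # Restore the stripped padding before decoding.
    return base64.urlsafe_b64decode(segment + "=" * (-len(segment) % 4))


def hs256(signing_input: str, secret: str) -> bytes:
    return hmac.new(secret.encode(), signing_input.encode(), hashlib.sha256).digest()


def sign_token(claims: dict, secret: str) -> str:
    """Hypothetical helper: build an HS256 JWT for local testing."""
    header = b64url_encode(json.dumps({"alg": "HS256", "typ": "JWT"}).encode())
    payload = b64url_encode(json.dumps(claims).encode())
    signature = b64url_encode(hs256(f"{header}.{payload}", secret))
    return f"{header}.{payload}.{signature}"


def check_token(token: str, sdk_key: str, secret: str,
                now: Optional[float] = None) -> list:
    """Hypothetical helper: return a list of problems (empty if none found)."""
    now = time.time() if now is None else now
    try:
        header, payload, signature = token.split(".")
        claims = json.loads(b64url_decode(payload))
        actual_sig = b64url_decode(signature)
    except ValueError:
        return ["malformed token"]
    if not isinstance(claims, dict):
        return ["malformed token"]

    problems = []
    # Assumption: the token is signed with HS256 using the SDK secret.
    if not hmac.compare_digest(actual_sig, hs256(f"{header}.{payload}", secret)):
        problems.append("signature mismatch")
    exp = claims.get("exp")
    if not isinstance(exp, (int, float)) or exp <= now:
        problems.append("expired or missing exp")
    # Assumption: the SDK key is carried in an "app_key" claim.
    if claims.get("app_key") != sdk_key:
        problems.append("SDK key mismatch")
    return problems
```

A signature or key mismatch usually points to mixed credentials. Keep this check server-side so the secret never ships inside the app.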

## Camera/mic/share unavailable

- Check that the macOS privacy prompts (Camera, Microphone, Screen Recording) were accepted and that the app has the required entitlements.
- Confirm that the intended device is selected and the session is active.
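
The static part of the permission check can be automated. This is a minimal sketch, assuming the app uses the Hardened Runtime and needs both camera and microphone; it looks for Apple's usage-description keys in `Info.plist` and the matching device entitlements. `audit_media_config` is a hypothetical helper.

```python
import plistlib

# Assumption: the app needs both camera and microphone under the Hardened Runtime.
# Each entry maps a feature to (Info.plist usage key, entitlement key).
REQUIRED = {
    "camera": ("NSCameraUsageDescription", "com.apple.security.device.camera"),
    "microphone": ("NSMicrophoneUsageDescription", "com.apple.security.device.audio-input"),
}


def audit_media_config(info_plist: bytes, entitlements_plist: bytes) -> list:
    """Hypothetical helper: list missing usage strings and entitlements."""
    info = plistlib.loads(info_plist)
    entitlements = plistlib.loads(entitlements_plist)
    problems = []
    for feature, (usage_key, entitlement) in REQUIRED.items():
        # Treat an empty or whitespace-only usage string as missing.
        if not str(info.get(usage_key, "")).strip():
            problems.append(f"{feature}: missing {usage_key}")
        if entitlements.get(entitlement) is not True:
            problems.append(f"{feature}: missing {entitlement}")
    return problems
```

Pass in the bytes of the built app's `Contents/Info.plist` and the target's `.entitlements` file. A clean result does not mean the user granted access; those grants, including Screen Recording, live in the system privacy settings.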

## Render or participant state mismatch

- Reconcile UI updates with the order in which delegate events arrive, so rendered views match participant state.
- Handle reconnects and window lifecycle transitions (such as close and reopen) explicitly.
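
One way to avoid these mismatches is to record delegate events in a single state object and derive the render list from it. This is a minimal sketch of that pattern; `SessionState` and its `on_*` methods are hypothetical names, not SDK delegate callbacks. It assumes user IDs are not reused after a leave and that a full participant snapshot is available after a reconnect.

```python
from dataclasses import dataclass, field


@dataclass
class SessionState:
    """Hypothetical model: delegate callbacks would forward events here."""
    participants: set = field(default_factory=set)
    video_on: set = field(default_factory=set)
    window_open: bool = True

    def on_join(self, user_id: str) -> None:
        self.participants.add(user_id)

    def on_leave(self, user_id: str) -> None:
        self.participants.discard(user_id)
        self.video_on.discard(user_id)

    def on_video(self, user_id: str, is_on: bool) -> None:
        # Recorded even before the join event, so early video events are not lost.
        # Assumption: user IDs are not reused after a leave.
        if is_on:
            self.video_on.add(user_id)
        else:
            self.video_on.discard(user_id)

    def on_reconnect(self, snapshot: dict) -> None:
        # Assumption: snapshot maps user ID -> video on/off for the current session.
        # Replace local state entirely, since events may have been missed.
        self.participants = set(snapshot)
        self.video_on = {uid for uid, is_on in snapshot.items() if is_on}

    def on_window(self, is_open: bool) -> None:
        self.window_open = is_open

    def render_targets(self) -> list:
        # Render only joined users with video on, and only while the window is open.
        if not self.window_open:
            return []
        return sorted(self.participants & self.video_on)
```

Because views come from `render_targets()` rather than from individual callbacks, a video event that arrives before its join, or after a leave, does not create a stray view.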

## Framework load issues

- Validate the framework's embed and sign settings in the Xcode target.
- Check that the framework supports the app's architectures (`arm64`, `x86_64`) and its minimum macOS version.
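
The compatibility check can be sketched by reading the Mach-O headers of the app and framework binaries and comparing version strings. This minimal sketch assumes 64-bit binaries and that you supply both minimum macOS versions yourself; `macho_archs` and `compat_problems` are hypothetical helpers.

```python
import struct

CPU_NAMES = {0x01000007: "x86_64", 0x0100000C: "arm64"}
FAT_ENTRY_SIZE = {0xCAFEBABE: 20, 0xCAFEBABF: 32}  # fat_arch, fat_arch_64
MH_MAGIC_64 = 0xFEEDFACF


def macho_archs(data: bytes) -> set:
    """Hypothetical helper: architectures listed in a Mach-O header."""
    (magic,) = struct.unpack_from(">I", data, 0)
    if magic in FAT_ENTRY_SIZE:
        # Universal binary: big-endian count, then one entry per slice,
        # each starting with its CPU type.
        (count,) = struct.unpack_from(">I", data, 4)
        step = FAT_ENTRY_SIZE[magic]
        cpus = [struct.unpack_from(">I", data, 8 + i * step)[0] for i in range(count)]
    else:
        # Assumption: a thin binary is 64-bit and little-endian.
        thin_magic, cpu = struct.unpack_from("<II", data, 0)
        if thin_magic != MH_MAGIC_64:
            raise ValueError("not a 64-bit Mach-O file")
        cpus = [cpu]
    return {CPU_NAMES.get(cpu, hex(cpu)) for cpu in cpus}


def parse_version(text: str) -> tuple:
    # Pad to three components so "11" and "11.0" compare as equal.
    parts = [int(p) for p in text.split(".")]
    return tuple((parts + [0, 0, 0])[:3])


def compat_problems(app: bytes, framework: bytes, app_min: str, fw_min: str) -> list:
    """Hypothetical helper: report architecture and deployment-target gaps."""
    problems = []
    missing = macho_archs(app) - macho_archs(framework)
    if missing:
        problems.append("framework lacks: " + ", ".join(sorted(missing)))
    if parse_version(app_min) < parse_version(fw_min):
        problems.append(f"app targets {app_min}, framework needs {fw_min}")
    return problems
```

For a quick manual check, `lipo -archs` on each binary lists its architectures.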
