# Video SDK React Native 5-Minute Preflight Runbook

Use this before deep debugging.

## Skill Doc Standard Note

- Skill entrypoint is `SKILL.md`.
- This runbook is an operational convention (recommended), not a required skill file.
- SDK/API names can change between versions; validate current names against the official docs or `raw-docs/` before release.

## 1) Confirm Integration Surface

- Confirm this is a Video SDK custom session flow for React Native (not Meeting SDK).
- Verify that UI and app state are driven by Video SDK session events, not Meeting SDK concepts.
- React Native wraps the native SDK, so check that JS-side state stays in sync with the native layer across the bridge.
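
One quick way to confirm the integration surface is to inspect the app's dependencies. A minimal sketch, assuming the two package names in the code (they are not taken from this runbook, so verify them against current docs); `detectSurface` is a hypothetical helper.

```typescript
// Assumption: package names may differ by release; verify against the docs.
const VIDEO_SDK_PKG = "@zoom/react-native-videosdk";
const MEETING_SDK_PKG = "@zoom/meetingsdk-react-native";

type Surface = "video-sdk" | "meeting-sdk" | "both" | "none";

// Hypothetical helper: pass the `dependencies` object from package.json.
function detectSurface(deps: Record<string, string>): Surface {
  const hasVideo = VIDEO_SDK_PKG in deps;
  const hasMeeting = MEETING_SDK_PKG in deps;
  if (hasVideo && hasMeeting) return "both";
  if (hasVideo) return "video-sdk";
  if (hasMeeting) return "meeting-sdk";
  return "none";
}
```

`meeting-sdk` or `none` suggests this runbook does not apply; `both` means you should confirm which SDK the failing screen uses.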

## 2) Confirm Required Credentials

- Video SDK app credentials (SDK Key/Secret) are stored server-side; the secret never ships in the app bundle.
- The session JWT is generated by the backend.
- Session fields (`sessionName`, `userName`, role type) are resolved before joining.
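
The credential checks above can be enforced where the backend builds the token payload. A minimal sketch: the claim names (`app_key`, `tpc`, `role_type`, `version`), the role values, and the two-hour lifetime are assumptions to verify against the current authorization docs, and `buildTokenClaims` is a hypothetical helper.

```typescript
interface SessionFields {
  sessionName: string;
  userName: string;
  roleType: 0 | 1; // Assumption: 0 = participant, 1 = host.
}

// Hypothetical backend helper: validates the fields, then builds unsigned claims.
function buildTokenClaims(sdkKey: string, fields: SessionFields, nowSec: number) {
  if (!fields.sessionName.trim() || !fields.userName.trim()) {
    throw new Error("sessionName and userName must be resolved before join");
  }
  const iat = nowSec - 30; // Backdate slightly to tolerate clock skew.
  return {
    app_key: sdkKey, // Assumed claim names; verify against the docs.
    tpc: fields.sessionName,
    role_type: fields.roleType,
    version: 1,
    iat,
    exp: iat + 2 * 60 * 60, // Assumed two-hour lifetime.
  };
}
```

The backend would then sign these claims with the SDK Secret and return only the signed token to the app.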

## 3) Confirm Lifecycle Order

1. Initialize the SDK client/context and register event listeners, so no early join event is missed.
2. Fetch the session token from the backend that generates it.
3. Join the session and establish media streams.
4. Handle participant, media, and control events while the session is active.
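
The order above can be sketched as a single async function. `SessionClient` and its methods are a hypothetical adapter, not the SDK's API; map each method to the names in your installed version.

```typescript
// Hypothetical adapter over the real SDK; all method names are placeholders.
interface SessionClient {
  init(): Promise<void>;
  onEvent(handler: (eventName: string) => void): void;
  join(args: { sessionName: string; userName: string; token: string }): Promise<void>;
  startMedia(): Promise<void>;
}

async function startSession(
  client: SessionClient,
  fetchToken: (sessionName: string) => Promise<string>, // Calls your backend.
  handleEvent: (eventName: string) => void,
  sessionName: string,
  userName: string,
): Promise<void> {
  await client.init(); // Step 1: initialize...
  client.onEvent(handleEvent); // ...and bind listeners before joining.
  const token = await fetchToken(sessionName); // Step 2.
  await client.join({ sessionName, userName, token }); // Step 3.
  await client.startMedia();
  // Step 4: from here on, handleEvent receives session events.
}
```

Fetching the token right before joining keeps the gap between issuance and use short.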

## 4) Confirm Event/State Handling

- Key participant state by user ID and session ID, not by list position or display name.
- Reconcile subscribe/unsubscribe transitions for video, audio, and share streams.
- Treat reconnect and device-change events as first-class state transitions.
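
One way to satisfy these checks is a pure reducer that holds one state object per session. A minimal sketch: the event names and shapes are hypothetical app-level types that SDK callbacks would be mapped onto, and resetting subscriptions on reconnect is an assumed conservative policy.

```typescript
type StreamKind = "video" | "audio" | "share";
type Subscriptions = Record<StreamKind, boolean>;

interface SessionState {
  connection: "connected" | "reconnecting";
  deviceId: string | null;
  participants: Record<string, Subscriptions>; // Keyed by user ID.
}

// Hypothetical app-level events, not SDK event names.
type SessionEvent =
  | { type: "userJoined"; userId: string }
  | { type: "userLeft"; userId: string }
  | { type: "streamChanged"; userId: string; stream: StreamKind; subscribed: boolean }
  | { type: "reconnecting" }
  | { type: "reconnected"; userIds: string[] }
  | { type: "deviceChanged"; deviceId: string };

const noStreams = (): Subscriptions => ({ video: false, audio: false, share: false });

function reduceSession(s: SessionState, e: SessionEvent): SessionState {
  switch (e.type) {
    case "userJoined":
      if (s.participants[e.userId]) return s; // Ignore duplicate callbacks.
      return { ...s, participants: { ...s.participants, [e.userId]: noStreams() } };
    case "userLeft": {
      const participants = { ...s.participants };
      delete participants[e.userId];
      return { ...s, participants };
    }
    case "streamChanged": {
      const current = s.participants[e.userId];
      if (!current) return s; // Late event for a user who already left.
      const updated = { ...current, [e.stream]: e.subscribed };
      return { ...s, participants: { ...s.participants, [e.userId]: updated } };
    }
    case "reconnecting":
      return { ...s, connection: "reconnecting" };
    case "reconnected": {
      // Assumed policy: rebuild the roster and mark every stream unsubscribed.
      const participants: Record<string, Subscriptions> = {};
      e.userIds.forEach((id) => { participants[id] = noStreams(); });
      return { ...s, connection: "connected", participants };
    }
    case "deviceChanged":
      return { ...s, deviceId: e.deviceId };
  }
}
```

Because the reducer is pure, it fits `useReducer` and can be replayed against a logged event sequence.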

## 5) Confirm Cleanup + Upgrade Posture

- Leave (or end) the session and release helper/client resources.
- Remove listeners to avoid duplicate callbacks on rejoin.
- Re-check wrapper and native SDK version compatibility before deploying an update.
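
Cleanup is easier to get right when every listener is tracked in one place. A minimal sketch, assuming each listener registration returns an object with a `remove()` method; `ListenerRegistry`, `leave`, and `release` are hypothetical names.

```typescript
// Assumption: registering a listener returns a handle with remove().
interface ListenerHandle {
  remove(): void;
}

// Hypothetical helper that remembers every handle until teardown.
class ListenerRegistry {
  private handles: ListenerHandle[] = [];

  track(handle: ListenerHandle): void {
    this.handles.push(handle);
  }

  count(): number {
    return this.handles.length;
  }

  removeAll(): void {
    // splice(0) empties the list, so a second call is a no-op.
    this.handles.splice(0).forEach((h) => h.remove());
  }
}

async function teardown(
  client: { leave(): Promise<void>; release(): void }, // Placeholder methods.
  registry: ListenerRegistry,
): Promise<void> {
  try {
    await client.leave();
  } finally {
    // Runs even if leave() rejects, so a rejoin starts with no stale listeners.
    registry.removeAll();
    client.release();
  }
}
```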

## 6) Quick Probes

- Token issuance and the join flow succeed end-to-end at least once.
- Audio/video publish and subscribe operations complete and fire the expected callbacks.
- Leave/rejoin works without leaking listeners or stream state.
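
The leave/rejoin probe can be automated by comparing counts after each cycle with a baseline. A minimal sketch: `ProbeTarget` is a hypothetical interface, and the two counters are assumed to come from the app's own bookkeeping rather than from the SDK.

```typescript
// Hypothetical interface; counters are assumed to be tracked by the app.
interface ProbeTarget {
  join(): Promise<void>;
  leave(): Promise<void>;
  listenerCount(): number;
  streamCount(): number;
}

// Returns one message per leak observed; an empty array means the probe passed.
async function probeRejoin(target: ProbeTarget, cycles = 3): Promise<string[]> {
  const baseListeners = target.listenerCount();
  const baseStreams = target.streamCount();
  const failures: string[] = [];
  for (let i = 1; i <= cycles; i++) {
    await target.join();
    await target.leave();
    if (target.listenerCount() > baseListeners) failures.push(`cycle ${i}: leaked listeners`);
    if (target.streamCount() > baseStreams) failures.push(`cycle ${i}: leaked streams`);
  }
  return failures;
}
```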

## 7) Fast Decision Tree

- Join fails immediately -> invalid or expired token, or session fields that do not match the token.
- Media state is stuck -> listeners bound late or in the wrong order, or a permission/device problem.
- Behavior is inconsistent after an update -> version mismatch between the wrapper and the native SDK.
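
For the first branch, decoding the token payload can separate an expired token from a field mismatch. A minimal sketch, assuming the session name is carried in a `tpc` claim, the payload is ASCII, and a global `atob` is available in your runtime; `diagnoseJoinToken` is a hypothetical helper.

```typescript
// Hypothetical helper: decodes the payload only and does NOT verify the signature.
function diagnoseJoinToken(jwt: string, sessionName: string, nowSec: number): string {
  const parts = jwt.split(".");
  if (parts.length !== 3) return "malformed token";

  let claims: { tpc?: string; exp?: number };
  try {
    // Convert base64url to padded base64 before decoding.
    const b64 = parts[1].replace(/-/g, "+").replace(/_/g, "/");
    claims = JSON.parse(atob(b64 + "===".slice((b64.length + 3) % 4)));
  } catch (err) {
    return "malformed token";
  }

  if (typeof claims.exp !== "number" || claims.exp <= nowSec) return "expired or missing exp";
  // Assumption: `tpc` holds the session name; verify against the docs.
  if (claims.tpc !== sessionName) return "session name mismatch";
  return "claims look valid";
}
```

If the claims look valid and the join still fails, check the signing key and secret on the backend next.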

## 8) Source Checkpoints

### Official docs

- https://developers.zoom.us/docs/video-sdk/react-native/
- https://marketplacefront.zoom.us/sdk/custom/reactnative/index.html

### Raw docs in repo

- `raw-docs/developers.zoom.us/docs/video-sdk/react-native/`
- `raw-docs/marketplacefront.zoom.us/sdk/video-sdk/reactnative/`
