---
name: zoom-video-sdk-react-native
description: |
  Zoom Video SDK for React Native. Use when building custom mobile video session experiences
  with @zoom/react-native-videosdk, event listeners, helper-based APIs, and backend JWT token flows.
user-invocable: false
triggers:
  - react native video sdk
  - zoom react native video sdk
  - "@zoom/react-native-videosdk"
  - custom video react native
  - react native session join
  - zoom videosdk react native
---

# Zoom Video SDK (React Native)

Use this skill for React Native apps that need a fully custom video session experience built on the Zoom Video SDK.

## Quick Links

1. **[Lifecycle Workflow](concepts/lifecycle-workflow.md)** - init -> listeners -> join -> helpers -> leave -> cleanup
2. **[SDK Architecture Pattern](concepts/sdk-architecture-pattern.md)** - provider + helper model
3. **[High-Level Scenarios](concepts/high-level-scenarios.md)** - common mobile product patterns
4. **[Setup Guide](examples/setup-guide.md)** - package + platform setup baseline
5. **[Session Join Pattern](examples/session-join-pattern.md)** - tokenized join flow
6. **[Event Handling Pattern](examples/event-handling-pattern.md)** - event listener to state routing
7. **[SKILL.md](SKILL.md)** - complete navigation
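
The Lifecycle Workflow order above (init -> listeners -> join -> helpers -> leave -> cleanup) can be sketched as a single function. This is a minimal sketch, assuming a hypothetical `SessionAdapter` that your app writes around the SDK. `SessionAdapter`, its methods, `fetchToken`, and `inSession` are illustrative names, not the `@zoom/react-native-videosdk` API.

```typescript
// Hypothetical adapter (assumption): map each method to the real SDK calls.
interface SessionAdapter {
  init(): Promise<void>;
  addListeners(): () => void; // returns a function that removes the listeners
  join(token: string): Promise<void>;
  leave(): Promise<void>;
  cleanup(): Promise<void>;
}

async function runSession(
  sdk: SessionAdapter,
  fetchToken: () => Promise<string>, // hypothetical call to your backend
  inSession: () => Promise<void>, // hypothetical helper work (audio, video, chat)
): Promise<void> {
  await sdk.init();
  let removeListeners: () => void = () => {};
  try {
    // Register before joining so events emitted during join are not missed.
    removeListeners = sdk.addListeners();
    await sdk.join(await fetchToken());
    try {
      await inSession();
    } finally {
      // Reached only after a successful join.
      await sdk.leave();
    }
  } finally {
    // Runs after init whether token fetch, join, or helper work succeeded or failed.
    removeListeners();
    await sdk.cleanup();
  }
}
```

The nested `finally` blocks skip `leave` when the join never succeeded but still release listeners and SDK resources.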

## Core Notes

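- Video SDK sessions are not Zoom Meetings; clients join them with a session token (a JWT).
- Generate the JWT on the backend so the signing secret never ships in the mobile app.
- The React Native wrapper exposes most features through helpers (audio, video, chat, share, recording, transcription, etc.).
- Derive UI state from SDK events so it stays in sync with changes the app did not initiate, such as other users joining or leaving.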
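
Backend JWT generation can be sketched with Node's built-in `crypto` module. This is a minimal sketch, assuming HS256 signing with the SDK secret and the claim names `app_key`, `tpc`, `role_type`, and `version`; confirm the claims, role values, and allowed lifetime against the official Zoom authorization docs. `createSessionToken` and the two-hour lifetime are illustrative choices.

```typescript
import { Buffer } from "node:buffer";
import { createHmac } from "node:crypto";

// Encode one JWT segment: JSON text as unpadded base64url.
function encodeSegment(value: object): string {
  return Buffer.from(JSON.stringify(value)).toString("base64url");
}

// Hypothetical helper. Server-side only: sdkSecret must never reach the app.
function createSessionToken(
  sdkKey: string,
  sdkSecret: string,
  sessionName: string,
  roleType: 0 | 1, // assumption: 1 = host, 0 = participant
  nowSeconds: number = Math.floor(Date.now() / 1000),
): string {
  const header = { alg: "HS256", typ: "JWT" }; // assumption: HS256
  const payload = {
    // Assumption: verify these claim names against the official docs.
    app_key: sdkKey,
    tpc: sessionName,
    role_type: roleType,
    version: 1,
    iat: nowSeconds,
    exp: nowSeconds + 2 * 60 * 60, // illustrative two-hour lifetime
  };
  const signingInput = `${encodeSegment(header)}.${encodeSegment(payload)}`;
  const signature = createHmac("sha256", sdkSecret)
    .update(signingInput)
    .digest("base64url");
  return `${signingInput}.${signature}`;
}
```

The endpoint that calls this should authenticate the user and choose the role itself, since a client-supplied role would let any caller request host privileges.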
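
One way to keep UI state event-driven is to translate each SDK callback into an app-level event and feed it to a pure reducer. This is a minimal sketch; the event names and state shape are hypothetical and do not match the SDK's own event identifiers or payloads.

```typescript
// Hypothetical app-level events (assumption): produced by your SDK listeners.
type SessionEvent =
  | { type: "sessionJoined" }
  | { type: "sessionLeft" }
  | { type: "userJoined"; userId: string }
  | { type: "userLeft"; userId: string };

// Hypothetical state shape (assumption).
interface SessionState {
  joined: boolean;
  userIds: string[];
}

const initialState: SessionState = { joined: false, userIds: [] };

function sessionReducer(state: SessionState, event: SessionEvent): SessionState {
  switch (event.type) {
    case "sessionJoined":
      return { ...state, joined: true };
    case "sessionLeft":
      // Reset so no stale participants carry into the next session.
      return initialState;
    case "userJoined":
      // Ignore repeats so a duplicate event does not list a user twice.
      return state.userIds.includes(event.userId)
        ? state
        : { ...state, userIds: [...state.userIds, event.userId] };
    case "userLeft":
      return {
        ...state,
        userIds: state.userIds.filter((id) => id !== event.userId),
      };
  }
}
```

In a component, pass `sessionReducer` and `initialState` to React's `useReducer` and call `dispatch` from each listener. Because the reducer is pure, it can be unit tested without a device.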

## References

- [React Native Reference Index](references/react-native-reference.md)
- [Module Map](references/module-map.md)
- [Official Sources](references/official-sources.md)
- [Deprecated and Contradictions](troubleshooting/deprecated-and-contradictions.md)

## Related Skills

- [zoom-video-sdk](../SKILL.md)
- [zoom-oauth](../../oauth/SKILL.md)
- [zoom-general](../../general/SKILL.md)

## Documentation Index

### Start Here

1. [SKILL.md](SKILL.md)
2. [Lifecycle Workflow](concepts/lifecycle-workflow.md)
3. [SDK Architecture Pattern](concepts/sdk-architecture-pattern.md)
4. [Setup Guide](examples/setup-guide.md)

### Concepts

- [Lifecycle Workflow](concepts/lifecycle-workflow.md)
- [SDK Architecture Pattern](concepts/sdk-architecture-pattern.md)
- [High-Level Scenarios](concepts/high-level-scenarios.md)

### Examples

- [Setup Guide](examples/setup-guide.md)
- [Session Join Pattern](examples/session-join-pattern.md)
- [Event Handling Pattern](examples/event-handling-pattern.md)

### References

- [React Native Reference Index](references/react-native-reference.md)
- [Module Map](references/module-map.md)
- [Official Sources](references/official-sources.md)

### Troubleshooting

- [Common Issues](troubleshooting/common-issues.md)
- [Version Drift](troubleshooting/version-drift.md)
- [Deprecated and Contradictions](troubleshooting/deprecated-and-contradictions.md)

## Operations

- [RUNBOOK.md](RUNBOOK.md) - 5-minute preflight and debugging checklist.
