# High-Level Scenarios

## 1. Branded mobile collaboration app

- Build custom session UI/UX with your own controls.
- Use chat for user-visible messages and the command channel for app-level signals between clients.
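
A minimal sketch of typed in-session commands, assuming the command channel carries plain strings. `AppCommand`, `encodeCommand`, `decodeCommand`, and the message shapes are hypothetical app code, not SDK APIs.

```typescript
// Hypothetical app-level messages; these shapes are not defined by the SDK.
type AppCommand =
  | { type: "reaction"; emoji: string }
  | { type: "raiseHand"; raised: boolean };

// Serialize a command to a string (assumption: the channel carries strings).
function encodeCommand(cmd: AppCommand): string {
  return JSON.stringify(cmd);
}

// Parse an incoming payload; return null for malformed or unknown commands.
function decodeCommand(raw: string): AppCommand | null {
  let value: unknown;
  try {
    value = JSON.parse(raw);
  } catch {
    return null;
  }
  if (typeof value !== "object" || value === null) return null;

  const { type, emoji, raised } = value as Record<string, unknown>;
  if (type === "reaction" && typeof emoji === "string") {
    return { type: "reaction", emoji };
  }
  if (type === "raiseHand" && typeof raised === "boolean") {
    return { type: "raiseHand", raised };
  }
  return null;
}
```

Returning `null` instead of throwing lets an older client ignore command types added in a newer app version.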

## 2. Telehealth/support app

- Join token-secured sessions from mobile clients.
- Confirm camera and microphone permissions and user consent before enabling media.
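
One way to gate the join step, sketched under the assumption that the app already has the permission results from the platform and a session token from its backend. `JoinPrerequisites`, `joinBlockers`, and the status and blocker names are hypothetical, and the consent rules that apply depend on your jurisdiction.

```typescript
// Hypothetical normalized permission result from the platform prompt.
type PermissionStatus = "granted" | "denied";

// Hypothetical inputs gathered before joining.
interface JoinPrerequisites {
  token: string | null; // assumption: issued by your backend
  camera: PermissionStatus;
  microphone: PermissionStatus;
  consentGiven: boolean; // recorded from your own consent screen
}

type Blocker = "token" | "camera" | "microphone" | "consent";

// List every unmet prerequisite; an empty list means the client may join.
function joinBlockers(p: JoinPrerequisites): Blocker[] {
  const blockers: Blocker[] = [];
  if (!p.token) blockers.push("token");
  if (p.camera !== "granted") blockers.push("camera");
  if (p.microphone !== "granted") blockers.push("microphone");
  if (!p.consentGiven) blockers.push("consent");
  return blockers;
}
```

Collecting all blockers at once lets the pre-join screen show everything the user still has to resolve.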

## 3. Creator/live event companion

- Clients join custom sessions as either host or audience.
- Enable features selectively: transcription, recording, screen sharing, and moderation.
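
A minimal sketch of selective feature gating, assuming each event has its own feature flags and each role has an allowed set. The role-to-feature mapping, `EventFlags`, and `enabledFeatures` are hypothetical choices for illustration, not SDK behavior.

```typescript
type Role = "host" | "audience";
type Feature = "transcription" | "recording" | "share" | "moderation";

// Hypothetical per-event flags; a missing flag counts as disabled.
type EventFlags = Partial<Record<Feature, boolean>>;

// Hypothetical policy: hosts may use everything, the audience only transcription.
const ROLE_FEATURES: Record<Role, readonly Feature[]> = {
  host: ["transcription", "recording", "share", "moderation"],
  audience: ["transcription"],
};

// A feature is shown only if the role allows it and the event enables it.
function enabledFeatures(role: Role, flags: EventFlags): Feature[] {
  return ROLE_FEATURES[role].filter((feature) => flags[feature] === true);
}
```

This check only decides which controls to render; it does not replace role enforcement outside the client.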

## 4. Enterprise field collaboration

- Operators join task sessions on mobile.
- Use the SDK helper modules for audio/video controls and to build remote-assistance flows.
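
One possible pattern is to compute the media changes a task needs, then map each change to the matching helper call. This is a sketch: `MediaState`, `planMediaActions`, and the action ordering are this example's own, not part of the SDK.

```typescript
// Hypothetical snapshot of the operator's local media state.
interface MediaState {
  micOn: boolean;
  videoOn: boolean;
  camera: "front" | "back";
}

// Action labels; map each one to a helper call in your app.
type MediaAction =
  | "muteAudio"
  | "unmuteAudio"
  | "startVideo"
  | "stopVideo"
  | "switchCamera";

// Return only the actions needed to move from `current` to `desired`.
function planMediaActions(current: MediaState, desired: MediaState): MediaAction[] {
  const actions: MediaAction[] = [];
  if (current.micOn !== desired.micOn) {
    actions.push(desired.micOn ? "unmuteAudio" : "muteAudio");
  }
  if (current.videoOn !== desired.videoOn) {
    actions.push(desired.videoOn ? "startVideo" : "stopVideo");
  }
  // In this plan, the camera switch runs after any start/stop video action.
  if (current.camera !== desired.camera) {
    actions.push("switchCamera");
  }
  return actions;
}

// Remote assistance: turn on mic and video, and use the back camera to show the work site.
const assistPlan = planMediaActions(
  { micOn: false, videoOn: false, camera: "front" },
  { micOn: true, videoOn: true, camera: "back" },
);
console.log(assistPlan.join(", ")); // unmuteAudio, startVideo, switchCamera
```

Planning from a state diff avoids redundant helper calls when the same request arrives twice.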
