# Lifecycle Workflow

Recommended flow for React Native Video SDK integrations:

1. Initialize the provider and SDK configuration.
2. Register SDK event listeners before joining, so early session events are not missed.
3. Join the session using a backend-signed JWT.
4. Drive media and other features through the SDK helpers.
5. Update UI and session state in response to event callbacks.
6. Leave the session and clean up SDK resources.
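
One way to handle step 5 is to translate each SDK callback into an app-level event and fold it into state with a pure reducer. This is a minimal sketch: `SessionState`, `SessionEvent`, the event names, and `sessionReducer` are all hypothetical app code, not SDK exports.

```typescript
// Hypothetical app-level state; not an SDK type.
type SessionStatus = "idle" | "joining" | "inSession" | "left";

interface SessionState {
  status: SessionStatus;
  userIds: string[];
}

// Hypothetical events that your SDK listeners would dispatch.
type SessionEvent =
  | { type: "joinRequested" }
  | { type: "sessionJoined" }
  | { type: "userJoined"; userId: string }
  | { type: "userLeft"; userId: string }
  | { type: "sessionLeft" };

const initialState: SessionState = { status: "idle", userIds: [] };

// Pure reducer: never mutates the state it receives.
function sessionReducer(state: SessionState, event: SessionEvent): SessionState {
  switch (event.type) {
    case "joinRequested":
      return { status: "joining", userIds: [] };
    case "sessionJoined":
      return { ...state, status: "inSession" };
    case "userJoined":
      // Ignore duplicate callbacks for a user that is already tracked.
      return state.userIds.includes(event.userId)
        ? state
        : { ...state, userIds: [...state.userIds, event.userId] };
    case "userLeft":
      return { ...state, userIds: state.userIds.filter((id) => id !== event.userId) };
    case "sessionLeft":
      // Drop the participant list once the session is over.
      return { status: "left", userIds: [] };
  }
}
```

A reducer of this shape can be passed to React's `useReducer(sessionReducer, initialState)`, with each listener calling `dispatch`. The UI then follows what the callbacks report instead of assuming that a requested action succeeded.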

## Sequence

```text
React Native app
  -> initSdk
  -> addListener(EventType...)
  -> joinSession(joinConfig)
  -> helper operations
  -> leaveSession
  -> cleanup
```
