# SDK Architecture Pattern

The React Native wrapper combines a provider/context with per-feature helper objects.

## Structure

- `ZoomVideoSdkProvider` bootstraps the SDK lifecycle.
- `useZoom()` (or the handler) exposes the helper modules.
- Helpers include session, user, audio, video, share, chat, recording, transcription, phone, CRC, annotation, and subsession.
- `useSdkEventListener` and `EventType` drive state updates from SDK events.
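
The relationship between these pieces can be sketched without React or the real SDK. In this minimal model, `mountProvider`, `useSdk`, `EventBus`, the helper methods, and the event names are all hypothetical stand-ins for the roles of `ZoomVideoSdkProvider`, `useZoom()`, and `useSdkEventListener` + `EventType`; they are not the SDK's API.

```typescript
// Assumption: every name below is a hypothetical stand-in, not a Zoom SDK API.
type SdkEventName = "sessionJoined" | "chatSent"; // plays the role of EventType
type SdkListener = (payload: string) => void;

class EventBus {
  private listeners = new Map<SdkEventName, Set<SdkListener>>();

  // Registers a listener and returns a function that removes it.
  on(eventName: SdkEventName, listener: SdkListener): () => void {
    const group = this.listeners.get(eventName) ?? new Set<SdkListener>();
    group.add(listener);
    this.listeners.set(eventName, group);
    return () => {
      group.delete(listener);
    };
  }

  emit(eventName: SdkEventName, payload: string): void {
    this.listeners.get(eventName)?.forEach((listener) => listener(payload));
  }
}

// The context value: one helper object per feature, plus the event source.
interface SdkContext {
  session: { join(sessionName: string): void };
  chat: { send(text: string): void };
  events: EventBus;
}

let activeContext: SdkContext | null = null;

// Provider role: creates the context and returns a teardown function.
function mountProvider(): () => void {
  const events = new EventBus();
  activeContext = {
    session: { join: (sessionName) => events.emit("sessionJoined", sessionName) },
    chat: { send: (text) => events.emit("chatSent", text) },
    events,
  };
  return () => {
    activeContext = null;
  };
}

// Hook role: helpers are reachable only while the provider is mounted.
function useSdk(): SdkContext {
  if (activeContext === null) {
    throw new Error("useSdk called outside the provider");
  }
  return activeContext;
}
```

Because the provider owns the context in this model, feature code never constructs helpers itself; it only looks them up.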

## Pattern

1. Resolve the helper from the context.
2. Call the helper API.
3. Handle the resulting event callback.
4. Update the UI or store from the event.
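
These four steps might look like the following sketch for muting a user. `FakeAudioHelper`, its methods, the event shape, and `store` are hypothetical, and the sketch assumes events arrive some time after the call; `deliverEvents` simulates that delay.

```typescript
// Assumption: hypothetical helper and event shape, not the Zoom SDK API.
type AudioStatusEvent = { userId: string; muted: boolean };
type AudioStatusListener = (e: AudioStatusEvent) => void;

class FakeAudioHelper {
  private listeners: AudioStatusListener[] = [];
  private pending: AudioStatusEvent[] = [];

  onStatusChanged(listener: AudioStatusListener): void {
    this.listeners.push(listener);
  }

  // Queues the status change instead of reporting it immediately.
  mute(userId: string): void {
    this.pending.push({ userId, muted: true });
  }

  // Simulates the native layer delivering queued events later.
  deliverEvents(): void {
    const batch = this.pending.splice(0);
    batch.forEach((e) => this.listeners.forEach((listener) => listener(e)));
  }
}

const sdkContext = { audioHelper: new FakeAudioHelper() };
const store: { muted: Record<string, boolean> } = { muted: {} };

// Step 1: resolve the helper from the context.
const { audioHelper } = sdkContext;

// Steps 3 and 4: registered before the call so the event is not missed;
// the callback is the only code that writes to the store.
audioHelper.onStatusChanged((e) => {
  store.muted[e.userId] = e.muted;
});

// Step 2: call the helper API. The store is unchanged at this point.
audioHelper.mute("user-1");
const mutedBeforeEvent = store.muted["user-1"];
console.log(mutedBeforeEvent); // undefined

audioHelper.deliverEvents();
console.log(store.muted["user-1"]); // true
```

Writing to the store from the callback, rather than right after the call, keeps the UI aligned with the state the event source actually reported.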

## Guidance

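- Centralize event handling logic in one module instead of spreading listeners across components.
- Treat helper return codes as versioned contracts: re-verify them when upgrading the SDK, and handle unrecognized codes explicitly.
- Guard advanced helpers behind capability checks where possible.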
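
One possible way to apply these guidelines is sketched here: a single reducer for events, one mapping for return codes, and a capability check before an advanced call. The event names, the code strings (`"Success"`, `"NoPermission"`), and the `RecordingHelper` interface are hypothetical and should be replaced with the values of the SDK version in use.

```typescript
// Assumption: event names, return codes, and RecordingHelper are hypothetical.
type SdkEvent =
  | { type: "sessionJoined" }
  | { type: "sessionLeft" }
  | { type: "recordingChanged"; active: boolean };

interface AppState {
  inSession: boolean;
  recording: boolean;
}

// Centralized event handling: each event maps to a new state in one place.
function reduceEvent(state: AppState, e: SdkEvent): AppState {
  switch (e.type) {
    case "sessionJoined":
      return { ...state, inSession: true };
    case "sessionLeft":
      return { inSession: false, recording: false };
    case "recordingChanged":
      return { ...state, recording: e.active };
  }
}

type Outcome = "ok" | "denied" | "unsupported" | "unknown";

// Return codes as a contract: anything not listed becomes "unknown"
// instead of being treated as success.
function toOutcome(code: string): Outcome {
  switch (code) {
    case "Success":
      return "ok";
    case "NoPermission":
      return "denied";
    default:
      return "unknown";
  }
}

interface RecordingHelper {
  canStart(): boolean;
  start(): string;
}

// Capability guard: skips the call if the helper is missing or reports no support.
function tryStartRecording(helper?: RecordingHelper): Outcome {
  if (!helper || !helper.canStart()) {
    return "unsupported";
  }
  return toOutcome(helper.start());
}
```

With this split, a return code that changes in an SDK upgrade requires an edit only in `toOutcome`, not at every call site.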
