# Event Handling Pattern

Attach listeners early (before joining a session, so join events are not missed) and route all event types through one centralized state handler.

## Prioritized events

- Session join/leave and error events
- User, video, audio, and share status changes
- Chat and command channel events
- Recording and transcription status events
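
One way to keep these groups explicit is to model them as a discriminated union, so the compiler flags any group the handler forgets. This is a minimal sketch: `SessionEvent`, its fields, and `describeEvent` are hypothetical app-level names, not SDK types.

```typescript
// Assumption: hypothetical app-level event model, not SDK identifiers.
type SessionEvent =
  | { kind: "session"; status: "joined" | "left" }
  | { kind: "error"; message: string }
  | {
      kind: "status";
      target: "user" | "video" | "audio" | "share";
      userId: string;
      active: boolean;
    }
  | { kind: "message"; channel: "chat" | "command"; senderId: string; text: string }
  | { kind: "service"; service: "recording" | "transcription"; active: boolean };

// Produces a one-line summary for each event group.
function describeEvent(event: SessionEvent): string {
  switch (event.kind) {
    case "session":
      return `session ${event.status}`;
    case "error":
      return `error: ${event.message}`;
    case "status":
      return `${event.target} ${event.active ? "on" : "off"} (${event.userId})`;
    case "message":
      return `${event.channel} from ${event.senderId}: ${event.text}`;
    case "service":
      return `${event.service} ${event.active ? "started" : "stopped"}`;
    default: {
      // Fails to compile if a new kind is added without a matching case.
      const unhandled: never = event;
      return unhandled;
    }
  }
}
```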

## Pattern

1. Register listeners once, near the app or session root, so each event is handled only once.
2. Map event payloads to typed state updates.
3. Remove every listener in a cleanup step that runs on unmount or session leave.

## Practical custom UI baseline

For a production-like test surface, implement a single custom session screen with:

- Join/leave actions
- Local controls: mute/unmute, video on/off
- Device controls: camera switch, speaker toggle
- Remote participant video tiles
- Timestamped event log panel

This minimal UI lets you validate the core media and event paths quickly, without depending on the sample app's more complex navigation.
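
A minimal sketch of the state behind such a screen, where each update also appends a timestamped log entry. `ScreenState`, `applyUpdate`, the field names, the initial values, and the 200-entry cap are all assumptions for illustration, and no SDK calls are made.

```typescript
interface LogEntry {
  timestamp: string; // ISO 8601, UTC
  message: string;
}

// Assumption: hypothetical state covering the screen's controls, tiles, and log.
interface ScreenState {
  joined: boolean;
  muted: boolean;
  videoOn: boolean;
  camera: "front" | "back";
  speakerOn: boolean;
  remoteUserIds: string[]; // one video tile per entry
  log: LogEntry[];
}

// Assumption: arbitrary cap that keeps the log panel bounded.
const MAX_LOG_ENTRIES = 200;

const initialScreenState: ScreenState = {
  joined: false,
  muted: true,
  videoOn: false,
  camera: "front",
  speakerOn: true,
  remoteUserIds: [],
  log: [],
};

// Merges a partial update and appends a log entry, dropping the oldest past the cap.
function applyUpdate(
  state: ScreenState,
  patch: Partial<Omit<ScreenState, "log">>,
  message: string,
  now: Date = new Date(),
): ScreenState {
  const entry: LogEntry = { timestamp: now.toISOString(), message };
  return { ...state, ...patch, log: [...state.log, entry].slice(-MAX_LOG_ENTRIES) };
}
```

Calling `applyUpdate` from the event handlers rather than from button presses should keep the controls and the log aligned with what the SDK actually reported.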
