# Session Join Pattern

## Flow

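1. Backend signs the Video SDK JWT, so the signing secret never ships in the app.
2. App builds the join config (session name, token, user name, audio/video options, idle timeout).
3. App calls `joinSession` with that config.
4. Event callbacks drive UI state.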
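
Step 1 can be sketched as a small Node.js helper that signs an HS256 JWT. This is a minimal sketch: `signVideoSdkJwt`, its parameters, and the two-hour lifetime are hypothetical, and the claim names (`app_key`, `tpc`, `role_type`, `version`, `iat`, `exp`) are assumed to match the current Video SDK auth docs, so check them before use.

```ts
import { Buffer } from 'node:buffer';
import { createHmac } from 'node:crypto';

// Hypothetical input shape for this sketch.
interface SignInput {
  sdkKey: string;
  sdkSecret: string; // Server-side only.
  sessionName: string;
  roleType: 0 | 1; // Assumed meaning: 0 = participant, 1 = host.
  nowSeconds?: number; // Injectable clock, useful in tests.
}

// Serializes a value to JSON and encodes it as unpadded base64url.
function encodeSegment(value: object): string {
  return Buffer.from(JSON.stringify(value)).toString('base64url');
}

// Hypothetical helper: returns a compact JWT (header.payload.signature).
function signVideoSdkJwt(input: SignInput): string {
  const iat = input.nowSeconds ?? Math.floor(Date.now() / 1000);
  const header = encodeSegment({ alg: 'HS256', typ: 'JWT' });
  // Assumption: claim names and the two-hour lifetime; verify against the SDK docs.
  const payload = encodeSegment({
    app_key: input.sdkKey,
    tpc: input.sessionName,
    role_type: input.roleType,
    version: 1,
    iat,
    exp: iat + 2 * 60 * 60,
  });
  const signature = createHmac('sha256', input.sdkSecret)
    .update(`${header}.${payload}`)
    .digest('base64url');
  return `${header}.${payload}.${signature}`;
}
```

Under these assumptions, the session name signed into `tpc` should be the same string the app later passes as `sessionName`.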

## Minimal shape

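Assumes `zoom` comes from the `useZoom()` hook in `@zoom/react-native-videosdk`; the `useJoinSession` wrapper is hypothetical.

```ts
import { useZoom } from '@zoom/react-native-videosdk'; // Assumed source of `zoom`.

// Hypothetical hook; use it under the SDK's provider component.
export function useJoinSession() {
  const zoom = useZoom();
  return async () => {
    await zoom.joinSession({
      sessionName: 'my-session',
      token: '<VIDEO_SDK_JWT>', // Signed by the backend.
      userName: 'Mobile User',
      audioOptions: { connect: true, mute: false }, // Join audio, unmuted.
      videoOptions: { localVideoOn: true }, // Start with the camera on.
      sessionIdleTimeoutMins: 40,
    });
  };
}
```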
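
Steps 2 to 4 of the flow can be sketched together to show UI state following events rather than the `joinSession` call. This is a minimal sketch against a hypothetical `SessionClient` interface, not the SDK's own types: `buildJoinConfig`, `joinAndTrack`, and `SessionState` are hypothetical, and the `addListener` shape and the event names `onSessionJoin` and `onSessionLeave` are assumptions.

```ts
// Hypothetical UI states for this sketch.
type SessionState = 'idle' | 'joining' | 'joined' | 'failed';

// Assumption: event names; verify against the SDK's event list.
type SessionEvent = 'onSessionJoin' | 'onSessionLeave';

interface JoinConfig {
  sessionName: string;
  token: string;
  userName: string;
  audioOptions: { connect: boolean; mute: boolean };
  videoOptions: { localVideoOn: boolean };
  sessionIdleTimeoutMins: number;
}

// Hypothetical stand-in for the `zoom` object; `addListener` is an assumed shape.
interface SessionClient {
  joinSession(config: JoinConfig): Promise<unknown>;
  addListener(event: SessionEvent, handler: () => void): { remove(): void };
}

// Hypothetical helper (step 2): fills in the same defaults as the minimal shape.
function buildJoinConfig(sessionName: string, token: string, userName: string): JoinConfig {
  return {
    sessionName,
    token,
    userName,
    audioOptions: { connect: true, mute: false },
    videoOptions: { localVideoOn: true },
    sessionIdleTimeoutMins: 40,
  };
}

// Hypothetical helper (steps 3 and 4): starts the join and returns a cleanup function.
function joinAndTrack(
  client: SessionClient,
  config: JoinConfig,
  onState: (state: SessionState) => void,
): () => void {
  let active = true;
  // Subscribe before joining so an early event is not missed.
  const subscriptions = [
    client.addListener('onSessionJoin', () => onState('joined')),
    client.addListener('onSessionLeave', () => onState('idle')),
  ];

  onState('joining');
  client.joinSession(config).catch(() => {
    // Ignore a rejection that arrives after cleanup has run.
    if (active) onState('failed');
  });

  return () => {
    active = false;
    subscriptions.forEach((subscription) => subscription.remove());
  };
}
```

Only the join event moves the state to `joined`; a resolved `joinSession` promise changes nothing. The returned function removes the listeners, so it fits as a `useEffect` cleanup.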
