# Setup Guide

## 1. Install package

```bash
npm install @zoom/react-native-videosdk
```

## 2. Wrap app with provider

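The `Root` component name and the `./App` import path are placeholders for your own entry point.

```tsx
import React from 'react';
import { ZoomVideoSdkProvider } from '@zoom/react-native-videosdk';
import App from './App'; // placeholder path to your app component

export default function Root() { // placeholder name
  return (
    <ZoomVideoSdkProvider
      config={{
        domain: 'zoom.us',
        enableLog: true,
        appGroupId: '<ios-app-group-if-needed>', // iOS only
      }}
    >
      <App />
    </ZoomVideoSdkProvider>
  );
}
```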

## 3. Platform baseline

- Configure the Android and iOS native prerequisites listed in the package docs.
- Confirm that your React Native version and native toolchain are compatible with the installed wrapper version.
- Implement a backend JWT signing endpoint, and fetch a token from it before joining a session.
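
The core of the signing endpoint might look like this minimal Node.js sketch of an HS256-signed JWT. The claim names (`app_key`, `tpc`, `role_type`, `version`), the role values, and the one-hour lifetime are assumptions to verify against Zoom's current Video SDK authentication docs; `signSessionJwt` and `encodeSegment` are hypothetical helpers.

```typescript
import { createHmac } from 'node:crypto';

// Hypothetical helper: serialize a JWT segment as base64url-encoded JSON.
function encodeSegment(value: object): string {
  return Buffer.from(JSON.stringify(value)).toString('base64url');
}

// Hypothetical helper: runs on the backend only, where the SDK secret lives.
function signSessionJwt(
  sdkKey: string,
  sdkSecret: string,
  sessionName: string,
  roleType: 0 | 1, // assumption: 1 = host, 0 = participant
  nowSeconds: number = Math.floor(Date.now() / 1000),
  ttlSeconds: number = 3600, // assumed lifetime; check the range Zoom accepts
): string {
  const header = { alg: 'HS256', typ: 'JWT' };
  // Assumed claim names; verify against Zoom's documentation.
  const payload = {
    app_key: sdkKey,
    tpc: sessionName,
    role_type: roleType,
    version: 1,
    iat: nowSeconds,
    exp: nowSeconds + ttlSeconds,
  };
  const signingInput = `${encodeSegment(header)}.${encodeSegment(payload)}`;
  // HS256: HMAC-SHA256 over "header.payload", keyed with the secret.
  const signature = createHmac('sha256', sdkSecret)
    .update(signingInput)
    .digest('base64url');
  return `${signingInput}.${signature}`;
}
```

The endpoint returns only the resulting token string, so the app receives a credential for one session without ever seeing the secret.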

## 4. Android build stability on Windows

- Prefer a short workspace path for Android builds (for example, `C:\temp\rn-video-sdk-example`).
- Deeply nested paths can destabilize native CMake/Gradle builds (for example, in reanimated build trees, or as repeated `build.ninja` regeneration).

## 5. Android SDK wiring for CLI runs

- Ensure `sdk.dir` in `android/local.properties` points to your Android SDK directory (escape `:` and `\` in Windows paths):

```properties
sdk.dir=C\:\\Users\\<user>\\AppData\\Local\\Android\\Sdk
```

- For shell-driven runs, set these environment variables before running `react-native run-android`:
  - `ANDROID_HOME`: the Android SDK directory
  - `ANDROID_SDK_ROOT`: the same SDK directory
  - `PATH`: must include the SDK's `platform-tools` directory
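
Both steps can be scripted. This sketch escapes a Windows path into an `sdk.dir` line and reports missing environment settings; `toSdkDirLine` and `findAndroidEnvProblems` are hypothetical helpers, and the check only looks at names, not whether the directories exist.

```typescript
import { delimiter } from 'node:path';

// Hypothetical helper: prefix each ":" and "\" with a backslash for a .properties file.
function toSdkDirLine(sdkPath: string): string {
  return `sdk.dir=${sdkPath.replace(/[\\:]/g, '\\$&')}`;
}

// Hypothetical helper: list the Android settings missing from an environment.
function findAndroidEnvProblems(
  env: Record<string, string | undefined>,
  pathDelimiter: string = delimiter, // ";" on Windows, ":" elsewhere
): string[] {
  const problems: string[] = [];
  for (const name of ['ANDROID_HOME', 'ANDROID_SDK_ROOT']) {
    if (!env[name]) problems.push(`${name} is not set`);
  }
  // Accept either slash style and an optional trailing separator.
  const hasPlatformTools = (env.PATH ?? '')
    .split(pathDelimiter)
    .some((entry) => /[\\/]platform-tools[\\/]?$/i.test(entry.trim()));
  if (!hasPlatformTools) problems.push('PATH does not include platform-tools');
  return problems;
}

for (const problem of findAndroidEnvProblems(process.env)) {
  console.warn(problem);
}
```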

## 6. Dependency pinning for copied sample projects

- If the project was copied from the SDK sources, do not keep the local relative dependency (`"@zoom/react-native-videosdk": "../"`) unless the parent package exists at that exact location.
- Install and pin a concrete version instead (for example, `@zoom/react-native-videosdk@2.4.5`) to avoid Metro resolution failures.
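
One way to catch leftovers from a copied sample is to scan the parsed `package.json` for path-based version specifiers. In this sketch, `findLocalPathDependencies` is a hypothetical helper, and the prefixes it matches are an assumed, non-exhaustive set.

```typescript
interface PackageManifest {
  dependencies?: Record<string, string>;
  devDependencies?: Record<string, string>;
}

// Assumed set of local specifiers: ".", "..", "./x", "../x", "/x", "file:", "link:".
const LOCAL_SPECIFIER = /^(\.{1,2}([\\/]|$)|\/|file:|link:)/;

// Hypothetical helper: names of dependencies that resolve to a local path.
function findLocalPathDependencies(manifest: PackageManifest): string[] {
  const all = { ...manifest.dependencies, ...manifest.devDependencies };
  return Object.entries(all)
    .filter(([, specifier]) => LOCAL_SPECIFIER.test(specifier))
    .map(([name]) => name);
}
```

To replace a flagged entry with an exact version rather than a caret range, run `npm install --save-exact @zoom/react-native-videosdk@2.4.5`.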

## 7. Security baseline

- Keep the Video SDK secret out of the mobile app; anything shipped in the bundle can be extracted.
- Issue short-lived JWTs scoped to a single session and user.
- Validate incoming session inputs on the server before signing a token.
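
Server-side validation might look like this allowlist sketch. The request fields (`sessionName`, `userName`), the character set, and the length limits are assumptions rather than Zoom's documented constraints, and `validateJoinRequest` is a hypothetical helper.

```typescript
// Hypothetical request shape sent by the app.
interface JoinRequest {
  sessionName: string;
  userName: string;
}

type ValidationResult =
  | { ok: true; value: JoinRequest }
  | { ok: false; error: string };

// Assumed limits; align them with Zoom's constraints and your own policy.
const SESSION_NAME_PATTERN = /^[A-Za-z0-9 _-]{1,100}$/;
const MAX_USER_NAME_LENGTH = 50;

// Hypothetical helper: validate an untrusted, already-parsed JSON body.
function validateJoinRequest(body: unknown): ValidationResult {
  if (typeof body !== 'object' || body === null) {
    return { ok: false, error: 'body must be an object' };
  }
  const { sessionName, userName } = body as Record<string, unknown>;
  if (typeof sessionName !== 'string' || !SESSION_NAME_PATTERN.test(sessionName)) {
    return { ok: false, error: 'invalid sessionName' };
  }
  if (typeof userName !== 'string') {
    return { ok: false, error: 'invalid userName' };
  }
  const trimmedName = userName.trim();
  if (trimmedName.length === 0 || trimmedName.length > MAX_USER_NAME_LENGTH) {
    return { ok: false, error: 'invalid userName' };
  }
  // Copy only the known fields so extra client-supplied keys are dropped.
  return { ok: true, value: { sessionName, userName: trimmedName } };
}
```

Because unknown keys are dropped, a client cannot request a role or token lifetime through this body; the server decides those from its own authentication state.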
