# Module Map

## Core wrapper

- `native/ZoomVideoSdk`
- provider/hooks modules (`ZoomVideoSdkProvider`, `hooks/useZoom`, `hooks/useSdkHandler`, `hooks/useSdkEventListener`)

## Helpers

- session/user helpers
- audio/video/share helpers
- chat/command channel helpers
- recording/live stream/live transcription helpers
- phone/CRC/annotation/subsession helpers
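
Because the helpers are split by feature, app code can depend on only the groups it uses. A minimal sketch: the `Helpers` interface, its methods (`mute`, `send`, `start`), and `announceAndMute` are hypothetical, and the methods are synchronous only to keep the example short.

```typescript
// Hypothetical helper groups; names and signatures are not the SDK's API.
interface Helpers {
  audio: { mute(userId: string): void };
  chat: { send(text: string): void };
  recording: { start(): void };
}

// Pick narrows the dependency to the two groups this function calls.
function announceAndMute(
  helpers: Pick<Helpers, "audio" | "chat">,
  userId: string,
): void {
  helpers.chat.send(`muting ${userId}`);
  helpers.audio.mute(userId);
}

// A fake that records calls; `recording` is not needed here.
const calls: string[] = [];
announceAndMute(
  {
    audio: { mute: (userId) => calls.push(`mute:${userId}`) },
    chat: { send: (text) => calls.push(`chat:${text}`) },
  },
  "user-1",
);
```

Narrow parameter types keep test fakes small, since unused groups never have to be stubbed.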

## Types and enums

- join/init config types
- event enum/type map
- error/status/permission/resolution enums
