# Official Sources

Primary sources used for this skill:

- Zoom docs: https://developers.zoom.us/docs/video-sdk/react-native/
- Zoom reference: https://marketplacefront.zoom.us/sdk/custom/reactnative/index.html
- Zoom quickstart repo: https://github.com/zoom/videosdk-reactnative-quickstart
- Local package archive: analysis of the React Native Video SDK zip

Crawled snapshots of the Zoom docs and reference sites:

- `skills/raw-docs/developers.zoom.us/docs/video-sdk/react-native/`
- `skills/raw-docs/marketplacefront.zoom.us/sdk/video-sdk/reactnative/`
