# React Native Reference Index

Primary source groups (paths and glob patterns under `raw-docs/`):

- `raw-docs/developers.zoom.us/docs/video-sdk/react-native/*.md`
- `raw-docs/marketplacefront.zoom.us/sdk/video-sdk/reactnative/index.md`
- `raw-docs/marketplacefront.zoom.us/sdk/video-sdk/reactnative/modules*.md`
- `raw-docs/marketplacefront.zoom.us/sdk/video-sdk/reactnative/classes/*.md`
- `raw-docs/marketplacefront.zoom.us/sdk/video-sdk/reactnative/types/*.md`
- `raw-docs/marketplacefront.zoom.us/sdk/video-sdk/reactnative/enums/*.md`
- `raw-docs/marketplacefront.zoom.us/sdk/video-sdk/reactnative/functions/*.md`
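
To check which files each pattern matches, the list above can be expanded with a short script. This is a minimal sketch, assuming `raw-docs/` sits directly under the directory passed in. The group labels and the names `REFERENCE_ROOT`, `SOURCE_GROUPS`, and `collect_sources` are hypothetical and introduced only for illustration.

```python
from pathlib import Path

# Shared prefix of the marketplacefront patterns (hypothetical constant name).
REFERENCE_ROOT = "raw-docs/marketplacefront.zoom.us/sdk/video-sdk/reactnative"

# Patterns match the list above; the dictionary keys are hypothetical labels.
SOURCE_GROUPS = {
    "docs": "raw-docs/developers.zoom.us/docs/video-sdk/react-native/*.md",
    "index": f"{REFERENCE_ROOT}/index.md",
    "modules": f"{REFERENCE_ROOT}/modules*.md",
    "classes": f"{REFERENCE_ROOT}/classes/*.md",
    "types": f"{REFERENCE_ROOT}/types/*.md",
    "enums": f"{REFERENCE_ROOT}/enums/*.md",
    "functions": f"{REFERENCE_ROOT}/functions/*.md",
}


def collect_sources(base_dir):
    """Map each group label to its sorted matches, relative to base_dir."""
    # Assumption: base_dir is the directory that contains raw-docs/.
    base = Path(base_dir)
    return {
        name: sorted(path.relative_to(base).as_posix() for path in base.glob(pattern))
        for name, pattern in SOURCE_GROUPS.items()
    }


if __name__ == "__main__":
    # Print a per-group file count for the current working directory.
    for group, files in collect_sources(".").items():
        print(f"{group}: {len(files)} file(s)")
```

A group whose directory is missing yields an empty list rather than an error, so a count of zero points to a source group that is absent locally.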

Reference index URL:

- https://marketplacefront.zoom.us/sdk/custom/reactnative/index.html
