# Common Issues

## Session join fails

- Validate the JWT's format, expiry, and claims.
- Ensure SDK initialization and provider setup have completed before joining.
- Check the join config field names against your installed package version (for example, `userName` vs `username` differs by version).
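
The token check can be sketched as a small debugging helper that reports format, expiry, and missing-claim problems before you attempt a join. It is a minimal sketch: `inspectJwt` is a hypothetical name, a global `atob` is assumed to exist in your JS runtime, and the list of required claims is left to the caller.

```typescript
// Decodes one base64url JWT segment. Assumes a global `atob` is available.
// Non-ASCII text is returned byte by byte, which is enough for these checks.
function decodeSegment(segment: string): string {
  const base64 = segment.replace(/-/g, "+").replace(/_/g, "/");
  const padding = "=".repeat((4 - (base64.length % 4)) % 4);
  return atob(base64 + padding);
}

// Hypothetical helper: returns a list of problems (empty if none were found).
// It does NOT verify the signature.
function inspectJwt(
  token: string,
  requiredClaims: string[],
  nowSeconds: number = Math.floor(Date.now() / 1000),
): string[] {
  const parts = token.split(".");
  if (parts.length !== 3) {
    return ["format: expected three dot-separated segments"];
  }

  let payload: unknown;
  try {
    payload = JSON.parse(decodeSegment(parts[1]));
  } catch {
    return ["format: payload is not base64url-encoded JSON"];
  }
  if (typeof payload !== "object" || payload === null) {
    return ["format: payload is not a JSON object"];
  }

  const claims = payload as Record<string, unknown>;
  const problems = requiredClaims
    .filter((claim) => !(claim in claims))
    .map((claim) => `missing claim: ${claim}`);

  // `exp` is in seconds since the Unix epoch, not milliseconds.
  const exp = claims["exp"];
  if (typeof exp !== "number") {
    problems.push("expiry: exp is missing or not a number");
  } else if (exp <= nowSeconds) {
    problems.push("expiry: token has expired");
  }
  return problems;
}
```

An empty result only rules out client-visible problems; a token signed with the wrong secret still passes this check and fails at join time.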

## Event callbacks appear inconsistent

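- Register listeners before joining where possible, so early events are not missed.
- Avoid registering the same listener from multiple screens; duplicates make a callback fire more than once per event.
- Unsubscribe listeners when the component unmounts.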
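
One way to cover deduplication and cleanup together is a registry that keeps at most one subscription per event. This is a minimal sketch: `SdkEmitter`, `Subscription`, and `createListenerRegistry` are hypothetical, and the `addListener`/`remove` shape is an assumption to adapt to whatever your installed package exposes.

```typescript
type Handler = (payload: unknown) => void;

// Assumed subscription shape; adapt to the real SDK object.
interface Subscription {
  remove(): void;
}

// Assumed emitter shape; adapt to the real SDK object.
interface SdkEmitter {
  addListener(event: string, handler: Handler): Subscription;
}

// Hypothetical registry: holds at most one active subscription per event.
function createListenerRegistry(emitter: SdkEmitter) {
  const active = new Map<string, Subscription>();

  return {
    // Removes any previous handler for this event before adding the new one.
    on(event: string, handler: Handler): void {
      active.get(event)?.remove();
      active.set(event, emitter.addListener(event, handler));
    },
    // Removes every subscription; call this on unmount.
    clear(): void {
      active.forEach((subscription) => subscription.remove());
      active.clear();
    },
  };
}
```

Create the registry once in the component that owns the session, register handlers before joining, and call `clear()` from the `useEffect` cleanup function. Because a later `on()` replaces the earlier handler, screens should read shared state rather than register their own listeners.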

## Helper methods return errors unexpectedly

- Confirm that the helper's preconditions (such as being in a session) hold before calling it.
- Re-check the app's permission state in the mobile OS.
- Map error enum values to readable names and log them for diagnosis.
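
These checks can be sketched as a precondition guard plus a lookup table for log messages. All names here (`HelperState`, `missingPreconditions`, `describeError`) and both error codes are hypothetical placeholders; fill the table from the error enum your package version exports.

```typescript
// Hypothetical app state, refreshed right before each helper call.
interface HelperState {
  inSession: boolean;
  permissionGranted: boolean;
}

// Lists the unmet preconditions (empty if the call may proceed).
function missingPreconditions(state: HelperState): string[] {
  const missing: string[] = [];
  if (!state.inSession) missing.push("not in session");
  if (!state.permissionGranted) missing.push("OS permission not granted");
  return missing;
}

// Placeholder codes, not real SDK enum values.
const ERROR_HINTS = new Map<string, string>([
  ["EXAMPLE_NOT_IN_SESSION", "called before join completed or after leave"],
  ["EXAMPLE_NO_PERMISSION", "check the OS permission for this feature"],
]);

// Builds a log line that always keeps the raw code, even when it is unmapped.
function describeError(helper: string, code: string): string {
  const hint = ERROR_HINTS.get(code) ?? "unmapped error code";
  return `${helper} failed with ${code}: ${hint}`;
}
```

Keeping the raw code in every message means enum values added in a newer release still show up in logs instead of being hidden behind a generic label.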

## Platform build/runtime issues

- Verify that your React Native version is compatible with the installed package version.
- Reinstall CocoaPods (iOS) and Gradle (Android) dependencies after package changes.
- Verify that the native bridge files are present and the native binaries are linked.
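
The version check can be scripted so it runs before a native build. This minimal sketch compares `major.minor.patch` numerically and ignores prerelease tags; `isWithinRange` is a hypothetical helper, and the supported bounds are assumed to come from the release notes of the package version you installed.

```typescript
// Extracts [major, minor, patch]; any prefix or prerelease suffix is ignored.
function parseVersion(version: string): number[] {
  const match = /(\d+)\.(\d+)\.(\d+)/.exec(version);
  if (!match) throw new Error(`not a version: ${version}`);
  return match.slice(1, 4).map(Number);
}

// Negative if a < b, zero if equal, positive if a > b.
function compareVersions(a: string, b: string): number {
  const left = parseVersion(a);
  const right = parseVersion(b);
  for (let i = 0; i < 3; i++) {
    if (left[i] !== right[i]) return left[i] - right[i];
  }
  return 0;
}

// Hypothetical helper: both bounds are inclusive and supplied by the caller.
function isWithinRange(installed: string, min: string, max: string): boolean {
  return (
    compareVersions(installed, min) >= 0 && compareVersions(installed, max) <= 0
  );
}
```

Compare the version actually installed (from `node_modules/react-native/package.json`), not the range declared in your own `package.json`. Numeric comparison matters here because plain string ordering puts `0.10.0` before `0.9.0`.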

## Android native build fails on Windows deep paths

Symptom:

- CMake or Gradle fails while building native modules (for example, repeated `build.ninja` dirty/regeneration failures).

Fix:

- Move the project to a short path (for example, `C:\temp\rn-video-sdk-example`).
- Clean the Android build artifacts and rebuild from the shorter path.
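
To estimate whether a candidate location is short enough, you can measure full path lengths before moving. This sketch assumes the failures come from the legacy Windows `MAX_PATH` limit (260 characters including the terminating null); `findOverlongPaths` is a hypothetical helper, and the relative paths should be copied from your own build log.

```typescript
// Assumption: the legacy MAX_PATH limit applies, leaving 259 usable characters.
const MAX_USABLE_PATH = 259;

// Hypothetical helper: returns the full paths that exceed the limit.
function findOverlongPaths(projectRoot: string, relativePaths: string[]): string[] {
  // Drop trailing separators so the join adds exactly one backslash.
  const root = projectRoot.replace(/[\\/]+$/, "");
  return relativePaths
    .map((relativePath) => `${root}\\${relativePath}`)
    .filter((fullPath) => fullPath.length > MAX_USABLE_PATH);
}
```

Run it with the current root and with `C:\temp\rn-video-sdk-example`; if only the current root produces results, path length is the likely cause.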

## Metro error: cannot resolve `@zoom/react-native-videosdk`

Symptom:

- A red error screen, pointing at `src/App.tsx` or raised while the startup bundle loads, reports that the module cannot be found.

Root cause:

- The dependency points to a relative local link (`../`) that no longer resolves once the project is copied to another location.

Fix:

- Install and pin a published package version (for example, `@zoom/react-native-videosdk@2.4.5`).
- Reinstall `node_modules` and restart Metro.
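
Other dependencies may carry the same kind of link, so it can help to scan `package.json` for all of them. A minimal sketch, assuming local links use a relative path or a `file:`/`link:` prefix; `findLocalLinks` is a hypothetical helper and the sample manifest is illustrative.

```typescript
interface Manifest {
  dependencies?: Record<string, string>;
  devDependencies?: Record<string, string>;
}

// Assumed local-link forms: "file:...", "link:...", ".", "..", "./x", "../x".
const LOCAL_LINK = /^(file:|link:|\.{1,2}([\\/]|$))/;

// Hypothetical helper: returns names of dependencies that point at local paths.
function findLocalLinks(manifest: Manifest): string[] {
  const all = { ...manifest.devDependencies, ...manifest.dependencies };
  return Object.keys(all).filter((pkg) => LOCAL_LINK.test(all[pkg]));
}

// Illustrative manifest reproducing the broken link.
const sampleManifest: Manifest = {
  dependencies: { "@zoom/react-native-videosdk": "../" },
};
console.log(findLocalLinks(sampleManifest));
```

Replace each reported entry with an exact published version such as `2.4.5`, then reinstall.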

## Android SDK/adb not detected by RN CLI

- Add `android/local.properties` with a valid `sdk.dir`.
- Ensure `ANDROID_HOME` and `ANDROID_SDK_ROOT` are set, and that `PATH` includes `platform-tools`, in the shell running `react-native run-android`.
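
Both steps can be sketched as small helpers: one formats the `sdk.dir` line and one inspects the environment. `sdkDirLine` and `checkAndroidEnv` are hypothetical names, and the checks only look at strings; they do not confirm that the directories exist.

```typescript
type Env = Record<string, string | undefined>;

// Backslash is an escape character in .properties files, so use forward slashes.
function sdkDirLine(sdkPath: string): string {
  return `sdk.dir=${sdkPath.replace(/\\/g, "/")}`;
}

// Hypothetical helper. `delimiter` is ";" on Windows and ":" on macOS/Linux.
function checkAndroidEnv(env: Env, delimiter: string): string[] {
  const problems: string[] = [];
  const home = env["ANDROID_HOME"];
  const root = env["ANDROID_SDK_ROOT"];

  if (!home) problems.push("ANDROID_HOME is not set");
  if (!root) problems.push("ANDROID_SDK_ROOT is not set");
  // Assumption: both variables should name the same SDK directory.
  if (home && root && home !== root) {
    problems.push("ANDROID_HOME and ANDROID_SDK_ROOT differ");
  }

  // Windows often spells the variable "Path".
  const entries = (env["PATH"] ?? env["Path"] ?? "").split(delimiter);
  if (!entries.some((entry) => /platform-tools[\\/]?$/.test(entry))) {
    problems.push("PATH does not include platform-tools");
  }
  return problems;
}
```

In a Node script, pass `process.env` and `path.delimiter`, and run it from the same shell you use for `react-native run-android`, since a shell opened earlier does not pick up later environment changes.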
