# Deprecations and Contradictions

The following issues were observed in the crawled docs/reference and in local package analysis:

## 1. Naming inconsistency in examples

- Some samples/docs use `username`; current typed wrappers often use `userName`.
- Action: normalize to the exact type definitions of the installed wrapper version.
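
One way to keep both spellings from leaking through the app is to normalize them in a single place. This is a minimal sketch, assuming the installed wrapper expects `userName`. `SampleIdentity`, `JoinIdentity`, and `normalizeIdentity` are hypothetical app-level names, not SDK exports.

```typescript
// Hypothetical input shape: values copied from samples may use either spelling.
interface SampleIdentity {
  userName?: string;
  username?: string;
}

// Assumption: the installed wrapper's types expect `userName`.
// Check the installed type definitions and rename this field if they differ.
interface JoinIdentity {
  userName: string;
}

function normalizeIdentity(input: SampleIdentity): JoinIdentity {
  // Prefer the typed spelling; fall back to the sample spelling if it is absent or empty.
  const userName = input.userName || input.username;
  if (!userName) {
    // Fail early instead of passing an unnamed user to the join call.
    throw new Error("A non-empty userName is required");
  }
  return { userName };
}
```

If a later wrapper release changes the field name, only `JoinIdentity` and the return statement need to change.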

## 2. README duplication/quality issues

- The join example in the package README contains a duplicated `videoOptions` block.
- Action: when README snippets and the typed API reference disagree, trust the typed API reference.
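
A duplicated block matters because repeated keys in one object are not merged: the last value replaces the earlier one. The sketch assumes the duplicate appears as two `videoOptions` keys in the same object. It uses `JSON.parse` because the TypeScript compiler normally rejects duplicate keys in an object literal. `optionA` and `optionB` are hypothetical placeholders, not SDK fields.

```typescript
// Hypothetical config text with `videoOptions` declared twice.
// `optionA` and `optionB` are placeholder names, not SDK fields.
const duplicatedConfig =
  '{"videoOptions":{"optionA":true},"videoOptions":{"optionB":true}}';

// The second `videoOptions` value replaces the first; nothing is merged.
const parsedConfig = JSON.parse(duplicatedConfig) as {
  videoOptions: Record<string, boolean>;
};

console.log(JSON.stringify(parsedConfig)); // {"videoOptions":{"optionB":true}}
```

When adapting such a snippet, keep a single `videoOptions` block and check its fields against the installed types.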

## 3. Deprecated annotation helper surface in reference

- The crawled reference shows deprecation markers on annotation helper type/class pages.
- Action: treat annotation helper APIs as version-sensitive and verify current support before building new features on them.
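
A possible guard combines an allowlist of wrapper versions the team has tested with a runtime check that the needed helper methods still exist. This is a sketch under assumptions: `VERIFIED_WRAPPER_VERSIONS`, its placeholder version string, and `canUseAnnotation` are hypothetical, and the caller supplies the helper object and method names from the installed types.

```typescript
// Hypothetical allowlist: "0.0.1" is a placeholder, not a real release.
// Replace it with the versions on which annotation was actually tested.
const VERIFIED_WRAPPER_VERSIONS: readonly string[] = ["0.0.1"];

function canUseAnnotation(
  installedVersion: string,
  helper: object | null | undefined,
  requiredMethods: readonly string[],
): boolean {
  // Untested versions are treated as unsupported until verified.
  if (VERIFIED_WRAPPER_VERSIONS.indexOf(installedVersion) === -1) {
    return false;
  }
  // The helper may be missing entirely if it was removed from the wrapper.
  if (helper == null) {
    return false;
  }
  // Every method the feature depends on must still be callable.
  const members = helper as Record<string, unknown>;
  return requiredMethods.every((method) => typeof members[method] === "function");
}
```

The method check only shows that the JavaScript surface exists, not that the native side still supports it, so the tested-version list carries most of the weight.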

## 4. "Not supported" notes in share docs

- The crawled React Native share docs explicitly mark some share paths/features as not supported.
- Action: gate share features behind runtime capability checks and provide fallback UI.
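
The gating can be reduced to a small function that turns a capability check into a UI state. This is a minimal sketch: `CapabilityProbe`, `ShareUiState`, and `resolveShareUi` are hypothetical app-level names, and the probe stands in for whatever support check the installed wrapper offers.

```typescript
// Hypothetical probe: wraps the real support check for one share feature.
// Assumption: the result is available synchronously.
type CapabilityProbe = () => boolean;

type ShareUiState =
  | { kind: "enabled" }
  | { kind: "fallback"; message: string };

function resolveShareUi(probe: CapabilityProbe | undefined): ShareUiState {
  let supported = false;
  try {
    // A missing probe is treated the same as "not supported".
    supported = probe !== undefined && probe();
  } catch {
    // A probe that throws also falls back instead of crashing the screen.
    supported = false;
  }
  return supported
    ? { kind: "enabled" }
    : { kind: "fallback", message: "Sharing is not available on this device." };
}
```

Defaulting to the fallback state means an unknown platform shows a message rather than a control that fails on tap. If the real check returns a promise, await it first and pass `() => result`.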

## 5. Large API surface drift risk

- The React Native reference includes many helpers/enums/types that change between releases.
- Action: pin exact versions and wrap helper/event APIs in app-level adapters so release changes stay contained.
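
An adapter boundary might translate raw SDK events into types the app owns, so that renamed events or fields touch one module. In this sketch every name is hypothetical, including `RawSdkUserEvent` and the event strings `sdkUserJoined` and `sdkUserLeft`; the real names should come from the installed type definitions.

```typescript
// Hypothetical raw payload: stands in for the wrapper's event shape.
interface RawSdkUserEvent {
  type: string;
  userId?: string;
}

// App-owned types: UI code depends on these, never on SDK types.
type ParticipantStatus = "joined" | "left";

interface ParticipantEvent {
  participantId: string;
  status: ParticipantStatus;
}

function toParticipantEvent(raw: RawSdkUserEvent): ParticipantEvent | null {
  // Events without an identifier cannot be mapped to a participant.
  if (!raw.userId) {
    return null;
  }
  // Placeholder event names: update this mapping when upgrading the wrapper.
  switch (raw.type) {
    case "sdkUserJoined":
      return { participantId: raw.userId, status: "joined" };
    case "sdkUserLeft":
      return { participantId: raw.userId, status: "left" };
    default:
      // Unrecognized event types are ignored until they are mapped.
      return null;
  }
}
```

For pinning, `npm install --save-exact <package>@<version>` records an exact version instead of a caret range, so upgrades happen deliberately and alongside an adapter review.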

## 6. External quickstart verification constraint

- Verifying the remote quickstart directly can fail in environments with restricted DNS or network access.
- Action: use the local package and crawled docs/reference as the baseline, and verify the quickstart once network access is available.
