# Version Drift

The React Native wrapper, the native Video SDKs, and the docs can drift independently, so a change in one may not be reflected in the others.
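
One way to make that drift visible is to record the last tested version of each layer and compare it with what is installed. This is a minimal sketch, assuming you collect the version strings yourself (for example from lockfiles); the layer names, `driftedLayers`, and the version numbers are hypothetical and not part of the SDK.

```typescript
// Hypothetical layer names, one per independently versioned component.
type Layer = "wrapper" | "iosSdk" | "androidSdk";
type VersionSet = Record<Layer, string>;

const LAYERS: Layer[] = ["wrapper", "iosSdk", "androidSdk"];

// Returns every layer whose installed version differs from the tested one.
function driftedLayers(tested: VersionSet, installed: VersionSet): Layer[] {
  return LAYERS.filter((layer) => tested[layer] !== installed[layer]);
}

// Placeholder versions, not real SDK releases.
const tested: VersionSet = { wrapper: "1.0.0", iosSdk: "1.0.0", androidSdk: "1.0.0" };
const installed: VersionSet = { wrapper: "1.0.0", iosSdk: "1.0.0", androidSdk: "1.1.0" };

console.log(driftedLayers(tested, installed).join(", ")); // prints "androidSdk"
```

The comparison is an exact string match rather than a semver range, so even a patch-level change is reported.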

## Upgrade checklist

1. Compare the wrapper package version and its exported type signatures before and after the upgrade.
2. Re-check join config property names and enum constants for renames, removals, or changed values.
3. Re-test the full lifecycle: init -> join -> media/helper calls -> leave -> cleanup.
4. Confirm that every event type used in app listeners still exists in the new version.
5. Re-run smoke tests on both iOS and Android.
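
The enum and event checks in steps 2 and 4 can be partly automated by diffing a saved snapshot of the constants against the upgraded package. This is a minimal sketch, assuming the constants are available as plain objects or TypeScript enums; `diffConstants`, `staleListeners`, and all event names below are hypothetical and not taken from the SDK.

```typescript
type Constants = Record<string, string | number>;

interface ConstantDiff {
  removed: string[];
  added: string[];
  changed: string[];
}

// Skips the numeric reverse-mapping keys that TypeScript numeric enums emit.
function memberNames(constants: Constants): string[] {
  return Object.keys(constants).filter((key) => isNaN(Number(key)));
}

// Step 2: compare a saved snapshot with the constants exported after the upgrade.
function diffConstants(before: Constants, after: Constants): ConstantDiff {
  const oldNames = memberNames(before);
  const newNames = memberNames(after);
  return {
    removed: oldNames.filter((name) => newNames.indexOf(name) === -1),
    added: newNames.filter((name) => oldNames.indexOf(name) === -1),
    changed: oldNames.filter(
      (name) => newNames.indexOf(name) !== -1 && before[name] !== after[name]
    ),
  };
}

// Step 4: list subscribed event values that no longer appear in the new constants.
function staleListeners(subscribed: string[], events: Constants): string[] {
  const values = memberNames(events).map((name) => events[name]);
  return subscribed.filter((value) => values.indexOf(value) === -1);
}

// Hypothetical event constants, not real SDK names.
const savedEvents: Constants = { Joined: "joined", Left: "left", Failed: "failed" };
const upgradedEvents: Constants = { Joined: "joined", Left: "leave", Error: "error" };

console.log(JSON.stringify(diffConstants(savedEvents, upgradedEvents)));
// prints {"removed":["Failed"],"added":["Error"],"changed":["Left"]}
console.log(staleListeners(["joined", "left"], upgradedEvents).join(", ")); // prints "left"
```

A rename appears as one removal plus one addition. This check only covers names and values, so it does not replace the lifecycle and smoke tests on real iOS and Android builds.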
