# Video SDK - Authorization

Generate JWT signatures for Video SDK authentication.

## Overview

Video SDK uses JWT (JSON Web Token) signatures to authenticate users joining video sessions. Signatures must be generated server-side to protect your SDK Secret.

**Important**: Unlike Zoom Meetings, Video SDK sessions are NOT pre-created. The `tpc` (topic) in your JWT can be any string you choose; the session is created when the first participant joins with that topic.
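
A toy model of this create-on-first-join behavior, for intuition only. The `sessions` map and `join` function are hypothetical; Zoom does this bookkeeping on its side and nothing here is an SDK call.

```javascript
// Toy model (hypothetical names, not SDK calls): tpc -> participant names
const sessions = new Map();

function join(tpc, name) {
  const created = !sessions.has(tpc);
  if (created) sessions.set(tpc, []); // the first join creates the session
  sessions.get(tpc).push(name);
  return { tpc, created, participants: [...sessions.get(tpc)] };
}

const first = join('room-123', 'alice');     // created: true
const second = join('room-123', 'bob');      // created: false, same session as alice
const other = join('game-lobby-5', 'carol'); // created: true, separate session
```

In the real SDK, the topic the client joins with must match the JWT `tpc` claim; a mismatch makes the join fail.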

## Prerequisites

- Video SDK Key and Secret from [Marketplace](https://marketplace.zoom.us/) (sign-in required)
- Server-side code to generate signatures

## JWT Structure

| Claim | Description |
|-------|-------------|
| `app_key` | Your SDK Key |
| `tpc` | Topic (session name): **any string you choose** |
| `role_type` | 0 = participant, 1 = host or co-host |
| `version` | Always `1` |
| `user_identity` | (Optional) Unique user identifier |
| `iat` | Issued-at time (Unix epoch, seconds) |
| `exp` | Expiration time (Unix epoch, seconds) |

**Note on `tpc` (Topic)**:
- Can be any string (e.g., `"room-123"`, `"consultation-abc"`, `"game-lobby-5"`)
- All users whose tokens carry the same `tpc` value join the same session
- The session is created automatically when the first user joins
- No API call is needed to create the session beforehand
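
To show how these claims become a token, here is a minimal HS256 signing sketch using only Node's built-in `crypto` module (it needs a Node version with `base64url` encoding). The `signHS256` helper and all credential values are placeholders, and `version: 1` follows Zoom's auth docs. In production, prefer a maintained JWT library such as `jsonwebtoken`.

```javascript
const { createHmac } = require('crypto');

// A JWT segment is base64url-encoded JSON
const encodeSegment = (obj) => Buffer.from(JSON.stringify(obj)).toString('base64url');

// Hypothetical helper: returns header.payload.signature
function signHS256(payload, secret) {
  const input = `${encodeSegment({ alg: 'HS256', typ: 'JWT' })}.${encodeSegment(payload)}`;
  const signature = createHmac('sha256', secret).update(input).digest('base64url');
  return `${input}.${signature}`;
}

const now = Math.floor(Date.now() / 1000); // JWT times are in seconds, not milliseconds
const token = signHS256({
  app_key: 'placeholder-key',
  tpc: 'room-123',
  role_type: 0,
  version: 1,
  user_identity: 'user-1',
  iat: now - 7200,
  exp: now + 10
}, 'placeholder-secret');

// The payload is encoded, not encrypted: anyone holding the token can read it
const claims = JSON.parse(Buffer.from(token.split('.')[1], 'base64url').toString());
```

Only the signature depends on the SDK Secret, so never put sensitive data in the claims.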

## Host and Co-Host via roleType

In Video SDK, host/co-host status is determined entirely by `role_type` in the JWT — not by runtime API calls.

| `role_type` | First to Join | Subsequent Joiners |
|-----------|--------------|-------------------|
| 1 | Host | Co-host |
| 0 | Participant | Participant |

- Only a host or co-host can call `client.leave(true)` to end the session for everyone
- When a participant calls `leave(true)`, only that participant leaves
- `makeHost()` and `makeManager()` calls are not needed; set `role_type` in the JWT instead
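
The table and rules above can be sketched as two pure functions. Both names are hypothetical and neither is an SDK API.

```javascript
// Hypothetical model of the role table.
function resolveRole(roleType, firstToJoin) {
  if (roleType === 0) return 'participant';
  if (roleType === 1) return firstToJoin ? 'host' : 'co-host';
  throw new RangeError(`role_type must be 0 or 1, got ${roleType}`);
}

// Hypothetical model of what leave(true) does for each role
function leaveTrueEffect(role) {
  return role === 'participant' ? 'leaves alone' : 'ends session for all';
}

const hostRole = resolveRole(1, true);    // 'host'
const coHostRole = resolveRole(1, false); // 'co-host'
const guestRole = resolveRole(0, false);  // 'participant'
```

A client UI could use the same check to decide whether to show an "End for all" button.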

### Session Creation Pattern (Bot as Host)

Use this pattern when a bot needs to create and manage the session:

1. **Bot** joins with `role_type: 1` → becomes host (creates the session)
2. **User A** joins with `role_type: 1` → becomes co-host
3. **Bot** leaves → User A remains co-host and can end the session
4. **User B** joins with `role_type: 0` → becomes a participant

Because each role comes from a signed token, this pattern avoids the race conditions of runtime host assignment. It does depend on the bot joining before any other `role_type: 1` user.

```javascript
// JWT generation examples
generateJWT(key, secret, sessionName, 1, 'SessionBot');    // Bot: host
generateJWT(key, secret, sessionName, 1, 'Advisor');       // Advisor: co-host
generateJWT(key, secret, sessionName, 0, 'Customer');      // Customer: participant
```
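
One way to enforce the join order is to withhold user tokens until the bot reports that it has joined. This is a minimal sketch: `createSessionGate` and its methods are hypothetical, and `sign` stands in for your real JWT signer.

```javascript
// Hypothetical gate: no user token is issued before the bot has joined
function createSessionGate(sign) {
  const botJoined = new Set(); // topics whose bot has confirmed joining

  return {
    botToken: (tpc) => sign(tpc, 1, 'SessionBot'),
    markBotJoined: (tpc) => { botJoined.add(tpc); },
    userToken(tpc, roleType, identity) {
      if (!botJoined.has(tpc)) throw new Error(`Bot has not joined ${tpc} yet`);
      return sign(tpc, roleType, identity);
    }
  };
}

// Stub signer for illustration; returns a readable string, not a JWT
const gate = createSessionGate((tpc, role, id) => `${tpc}:${role}:${id}`);

const botStub = gate.botToken('consultation-abc');
gate.markBotJoined('consultation-abc'); // call once the bot's join succeeds
const advisorStub = gate.userToken('consultation-abc', 1, 'Advisor');
```

The in-memory `Set` only works for a single server process; a multi-instance deployment would need shared storage.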

## Signature Generation Best Practices

### Short-Lived Tokens (Recommended)

Generate tokens with a short expiry to limit how long a leaked token is usable:

```javascript
const iat = Math.floor(Date.now() / 1000) - 7200; // 2 hours in the past
const exp = Math.floor(Date.now() / 1000) + 10;   // 10 seconds from now

const payload = {
  app_key: SDK_KEY,
  tpc: topic,
  role_type: role,
  user_identity: userIdentity,
  iat: iat,
  exp: exp
};
```

**Why this works:**
- `exp` is only 10 seconds after generation (short-lived for security)
- `iat` is set 2 hours in the past to satisfy Zoom's requirement that `exp - iat >= 2 hours`
- Token is generated just before joining, so 10 second window is sufficient
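
The trick works because two different quantities are in play: the nominal span (`exp - iat`) and the time actually remaining (`exp - now`). A small sketch of that arithmetic follows; `inspectWindow` is a hypothetical helper and the fixed timestamp is arbitrary.

```javascript
// Hypothetical helper: all values are Unix epoch seconds
function inspectWindow({ iat, exp }, nowSec) {
  return {
    spanSec: exp - iat,         // nominal lifetime, inflated by backdating iat
    remainingSec: exp - nowSec, // real usable lifetime
    expired: nowSec >= exp      // a JWT is valid only before exp
  };
}

const t0 = 1700000000; // arbitrary generation time
const times = { iat: t0 - 7200, exp: t0 + 10 };

const atIssue = inspectWindow(times, t0);      // span 7210, remaining 10, not expired
const tooLate = inspectWindow(times, t0 + 10); // span 7210, remaining 0, expired
```

Network latency and server clock drift both eat into those 10 seconds, so widen the window if joins fail intermittently.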

### Server-Side Example (Node.js)

```javascript
const jwt = require('jsonwebtoken');

function generateSignature(sdkKey, sdkSecret, topic, role, userIdentity) {
  const iat = Math.floor(Date.now() / 1000) - 7200; // 2 hours ago
  const exp = Math.floor(Date.now() / 1000) + 10;   // 10 seconds from now
  
  const payload = {
    app_key: sdkKey,
    tpc: topic,
    role_type: role,
    user_identity: userIdentity || '',
    iat: iat,
    exp: exp
  };
  
  return jwt.sign(payload, sdkSecret, { algorithm: 'HS256' });
}
```

## Security Guidelines

| Do | Don't |
|----|-------|
| Generate signatures server-side | Expose the SDK Secret in client code |
| Use short expiry times | Use long-lived tokens |
| Authenticate the user before generating a signature | Generate signatures for unauthenticated users |
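
A framework-agnostic sketch of a signature endpoint that follows these guidelines. `authenticate`, `roleFor`, `sign`, and the request/response shapes are all hypothetical stand-ins for your own auth layer, access rules, and JWT signer.

```javascript
// Hypothetical handler factory: dependencies are injected by your app
function createSignatureHandler({ authenticate, roleFor, sign }) {
  return function handle({ authToken, topic }) {
    const user = authenticate(authToken);
    if (!user) return { status: 401, body: { error: 'unauthenticated' } };

    // The server picks the role; it is never read from the request
    const role = roleFor(user, topic);
    if (role !== 0 && role !== 1) return { status: 403, body: { error: 'forbidden' } };

    // Only the signature is returned; the SDK Secret stays inside sign()
    return { status: 200, body: { signature: sign(topic, role, user.id) } };
  };
}

// Stub dependencies for illustration
const users = new Map([['token-a', { id: 'Advisor', staff: true }]]);
const handle = createSignatureHandler({
  authenticate: (authToken) => users.get(authToken),
  roleFor: (user, topic) => (topic === 'room-123' ? (user.staff ? 1 : 0) : null),
  sign: (topic, role, id) => `${topic}:${role}:${id}` // readable string, not a JWT
});

const ok = handle({ authToken: 'token-a', topic: 'room-123' });     // status 200
const denied = handle({ authToken: 'unknown', topic: 'room-123' }); // status 401
```

Choosing the role server-side matters because `role_type: 1` grants the ability to end the session for everyone.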

## Resources

- **Auth docs**: https://developers.zoom.us/docs/video-sdk/auth/
