# Zoom Video SDK Environment Variables

## Standard `.env` keys

| Variable | Required | Used for | Where to find |
| --- | --- | --- | --- |
| `ZOOM_VIDEO_SDK_KEY` | Yes | Video SDK app identity | Zoom Marketplace -> Video SDK app -> App Credentials |
| `ZOOM_VIDEO_SDK_SECRET` | Yes (server only) | Video SDK token/signature generation | Zoom Marketplace -> Video SDK app -> App Credentials |
| `VIDEO_SDK_TOKEN_ENDPOINT` | Yes | URL your clients call to fetch a short-lived Video SDK token | Your backend deployment config |
| `VIDEO_SDK_BASE_URL` | Optional | Base URL for your app backend | URL of your deployed environment |
| `VIDEO_SDK_SESSION_NAME` | Runtime | Session/topic identifier | Created by your app workflow |
| `VIDEO_SDK_USER_NAME` | Runtime | Display name in session | App user profile/context |
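
A minimal sketch of validating these keys at startup, so a missing value fails early and the secret stays on the server. The `load_config` helper is hypothetical, and the split of required keys between `server` and `client` roles is an assumption; adjust it to match your deployment.

```python
import os
from typing import Dict, Mapping, Optional

# Assumption: which role needs which required key depends on your deployment.
REQUIRED = {
    "server": ("ZOOM_VIDEO_SDK_KEY", "ZOOM_VIDEO_SDK_SECRET"),
    "client": ("VIDEO_SDK_TOKEN_ENDPOINT",),
}
OPTIONAL = ("VIDEO_SDK_BASE_URL",)


def load_config(role: str, env: Optional[Mapping[str, str]] = None) -> Dict[str, str]:
    """Hypothetical helper: return the config for a role, or raise if it is invalid."""
    env = os.environ if env is None else env

    # The secret is server only, so reject any client environment that contains it.
    if role == "client" and env.get("ZOOM_VIDEO_SDK_SECRET"):
        raise RuntimeError("ZOOM_VIDEO_SDK_SECRET must not be set for clients")

    # Empty strings count as missing.
    missing = [name for name in REQUIRED[role] if not env.get(name)]
    if missing:
        raise RuntimeError("Missing environment variables: " + ", ".join(missing))

    config = {name: env[name] for name in REQUIRED[role]}
    # Optional keys are included only when they have a value.
    config.update({name: env[name] for name in OPTIONAL if env.get(name)})
    return config
```

The two `Runtime` keys are left out on purpose: they come from your app workflow and user context, so they may not exist yet at startup.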

## Runtime-only values

- `VIDEO_SDK_TOKEN` / `VIDEO_SDK_JWT` (short-lived; generated server-side)
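
A minimal sketch of generating this value on the server from `ZOOM_VIDEO_SDK_KEY`, `ZOOM_VIDEO_SDK_SECRET`, and `VIDEO_SDK_SESSION_NAME`. It uses the HS256 algorithm, the claim names (`app_key`, `tpc`, `role_type`, `version`), the role values, and the two-hour lifetime from this plugin's other token examples; the `generate_token` helper is hypothetical.

```python
import base64
import hashlib
import hmac
import json
import time
from typing import Optional


def _b64url(data: bytes) -> str:
    # JWT segments use URL-safe base64 without padding.
    return base64.urlsafe_b64encode(data).rstrip(b"=").decode("ascii")


def generate_token(
    key: str,
    secret: str,
    session_name: str,
    role_type: int = 0,  # 0 = participant, 1 = host.
    ttl_seconds: int = 7200,  # 2 hours.
    now: Optional[int] = None,
) -> str:
    """Hypothetical helper: build an HS256-signed JWT. Run on the server only."""
    issued_at = int(time.time()) if now is None else now
    header = {"alg": "HS256", "typ": "JWT"}
    payload = {
        "app_key": key,
        "tpc": session_name,
        "role_type": role_type,
        "version": 1,
        "iat": issued_at,
        "exp": issued_at + ttl_seconds,
    }
    # The signature covers "<header>.<payload>" in encoded form.
    signing_input = ".".join(
        _b64url(json.dumps(part, separators=(",", ":")).encode("utf-8"))
        for part in (header, payload)
    )
    signature = hmac.new(
        secret.encode("utf-8"), signing_input.encode("ascii"), hashlib.sha256
    ).digest()
    return f"{signing_input}.{_b64url(signature)}"
```

The handler behind `VIDEO_SDK_TOKEN_ENDPOINT` would call a function like this per request and return only the token, so the secret never reaches the client. The standard library keeps the sketch self-contained; a maintained JWT library is the usual choice in production.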

## Notes

- Some older samples use `ZOOM_SDK_KEY`/`ZOOM_SDK_SECRET`; prefer the explicit `ZOOM_VIDEO_SDK_*` names.
- Platform-specific variants:
  - [Android env vars](../android/references/environment-variables.md)
  - [iOS env vars](../ios/references/environment-variables.md)
  - [macOS env vars](../macos/references/environment-variables.md)
  - [Unity env vars](../unity/references/environment-variables.md)
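
When adapting an older sample, one option is to read the explicit `ZOOM_VIDEO_SDK_*` name first and fall back to the legacy name with a warning. This is a minimal sketch: the `read_credential` helper is hypothetical, and it assumes the legacy variables hold Video SDK credentials rather than credentials for another Zoom app type.

```python
import os
import warnings
from typing import Mapping, Optional

# Assumption: the legacy variables hold Video SDK app credentials.
LEGACY_NAMES = {
    "ZOOM_VIDEO_SDK_KEY": "ZOOM_SDK_KEY",
    "ZOOM_VIDEO_SDK_SECRET": "ZOOM_SDK_SECRET",
}


def read_credential(name: str, env: Optional[Mapping[str, str]] = None) -> str:
    """Hypothetical helper: prefer the explicit name, then try the legacy one."""
    env = os.environ if env is None else env
    if env.get(name):
        return env[name]

    legacy = LEGACY_NAMES.get(name)
    if legacy and env.get(legacy):
        # The warning names the variables only, never their values.
        warnings.warn(f"{legacy} is a legacy name; rename it to {name}", stacklevel=2)
        return env[legacy]

    raise KeyError(f"{name} is not set")
```

The explicit name wins when both are set, so the fallback can be deleted once every environment has been renamed.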
