---
title: "Forum-Derived Top Questions (Video SDK)"
---

# Forum-Derived Top Questions (Video SDK)

Use this as a checklist of the questions developers ask most often about the **Zoom Video SDK**.

## Fast Routing Questions (Ask First)

- Platform: **Web** vs **React Native** vs **Flutter** vs **Linux**
- UI style: **UI Toolkit** vs **Custom UI**
- Use case: 1:1 call, group session, audio-only room, screen share, recording, etc.
- Inputs available: `sdkKey`, `sdkSecret` (server only), `topic` (the session name), `userName`, `password`, and the signature (a JWT)

## Signatures (Common Failure Point)

- Generate signatures server-side; never ship `sdkSecret` to clients.
- If joins fail, check whether the signature has expired and whether the signing server's clock is skewed.
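
A minimal server-side sketch of both points, assuming Node.js and an HS256-signed JWT. The claim names (`app_key`, `tpc`, `role_type`, `version`), the 30-second backdate, and the 2-hour lifetime are assumptions to verify against the current Video SDK auth docs. `createSignature` and `checkSignatureTimes` are hypothetical helper names.

```javascript
const { createHmac } = require("node:crypto");

// Serialize an object as a base64url-encoded JWT segment.
const encodeSegment = (obj) =>
  Buffer.from(JSON.stringify(obj)).toString("base64url");

// Hypothetical helper. Run on the server only: it needs sdkSecret.
function createSignature({ sdkKey, sdkSecret, topic, role, now = Date.now() }) {
  // Assumption: backdate iat by 30 s to tolerate small clock skew.
  const iat = Math.floor(now / 1000) - 30;
  // Assumption: 2-hour lifetime.
  const exp = iat + 2 * 60 * 60;

  const header = { alg: "HS256", typ: "JWT" };
  // Assumption: claim names; confirm against the Video SDK auth docs.
  const payload = {
    app_key: sdkKey,
    tpc: topic,
    role_type: role,
    version: 1,
    iat,
    exp,
  };

  const unsigned = `${encodeSegment(header)}.${encodeSegment(payload)}`;
  const mac = createHmac("sha256", sdkSecret).update(unsigned).digest("base64url");
  return `${unsigned}.${mac}`;
}

// Hypothetical helper. Decodes the payload (without verifying the MAC)
// and compares iat/exp to a reference clock.
function checkSignatureTimes(signature, now = Date.now()) {
  const payloadJson = Buffer.from(signature.split(".")[1], "base64url").toString("utf8");
  const { iat, exp } = JSON.parse(payloadJson);
  const nowSeconds = Math.floor(now / 1000);

  if (nowSeconds >= exp) return "expired";
  if (nowSeconds < iat) return "issued-in-future"; // signer's clock is ahead
  return "ok";
}
```

Running `checkSignatureTimes` on a machine with a trusted clock separates the two timing failures: `"expired"` points to a stale token, while `"issued-in-future"` points to a signing server whose clock runs fast.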

## Lifecycle Ordering (Very Common Bug)

Developers frequently call APIs out of order, for example calling `getMediaStream()` before `join()` has resolved.

Required order (Web):
1. `client = ZoomVideo.createClient()`
2. `await client.init(...)`
3. `await client.join(...)`
4. `stream = client.getMediaStream()` (only after join)
5. `await stream.startVideo()` / `await stream.startAudio()`
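
The steps above can be sketched as two functions. `joinSession` and `startMedia` are hypothetical helper names, and the `init("en-US", "Global")` arguments and the `join(topic, signature, userName, password)` argument order are assumptions to check against your SDK version. `ZoomVideo` is passed in as a parameter so the ordering can be tested without a live session.

```javascript
// Hypothetical helper covering steps 1-4.
async function joinSession(ZoomVideo, { topic, signature, userName, password }) {
  const client = ZoomVideo.createClient();

  // Assumption: language and asset-location arguments for init().
  await client.init("en-US", "Global");

  // Assumption: argument order for join().
  await client.join(topic, signature, userName, password);

  // Only reached once join() has resolved.
  const stream = client.getMediaStream();
  return { client, stream };
}

// Hypothetical helper covering step 5.
async function startMedia(stream) {
  await stream.startVideo();
  await stream.startAudio();
}
```

Returning `stream` from `joinSession` means callers cannot obtain it before the join completes. Keeping `startMedia` separate lets you call it from a click handler, since browser autoplay policies can block audio that does not start from a user gesture.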

## Rendering and Events

Common asks:
- “Why is remote video not showing?”
- “How do I render self-view / peer video?”

Answer pattern:
- Emphasize event-driven rendering: attach or detach video in response to events such as `user-added` and `peer-video-state-change`
- On Web, prefer `attachVideo()` / `detachVideo()` where supported
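
A minimal Web sketch of this pattern, run after joining. `wireVideoRendering` is a hypothetical helper name. The event payload shape (`action` of `"Start"` / `"Stop"`, `userId`), `client.getAllUser()` with a `bVideoOn` flag, and the return values of `attachVideo()` / `detachVideo()` are assumptions to confirm against your SDK version.

```javascript
// Hypothetical helper. `container` is the DOM element that holds video tiles;
// `quality` is a video quality value accepted by attachVideo().
async function wireVideoRendering(client, stream, container, quality) {
  const show = async (userId) => {
    // Assumption: attachVideo() resolves to an element that must be appended.
    const element = await stream.attachVideo(userId, quality);
    container.appendChild(element);
  };

  const hide = async (userId) => {
    // Assumption: detachVideo() resolves to one element or an array of them.
    const detached = await stream.detachVideo(userId);
    for (const element of [].concat(detached).filter(Boolean)) {
      element.remove();
    }
  };

  // Assumption: payload is { action: "Start" | "Stop", userId }.
  client.on("peer-video-state-change", ({ action, userId }) =>
    (action === "Start" ? show(userId) : hide(userId)).catch(console.error)
  );

  // Render users whose camera was already on before the listener was added.
  // Assumption: getAllUser() returns objects with userId and bVideoOn.
  const alreadyOn = client.getAllUser().filter((user) => user.bVideoOn);
  await Promise.all(alreadyOn.map((user) => show(user.userId)));

  return { show, hide };
}
```

The initial pass over existing users matters because a listener only sees changes that happen after it is registered. For self-view, call the returned `show` with the local user's ID once `startVideo()` resolves.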

## UI Toolkit Questions

Common asks:
- Retrieving errors and logs from the UI Toolkit
- Capturing images or snapshots in the UI Toolkit
- Detecting screen sharing when using the UI Toolkit

Answer pattern:
- Confirm both the UI Toolkit version and the SDK version
- Clarify which features the UI Toolkit handles itself and which require the underlying SDK APIs

## React Native / Flutter

Common asks:
- Camera and microphone permissions
- Native build issues
- Background/foreground behavior
- Audio routing and device disconnects

Answer pattern:
- Ask for the platform version and the SDK wrapper version
- Ask for minimal reproduction steps and logs

