---
title: "Video SDK Licensing and Account Prereqs"
---

# Video SDK Licensing and Account Prereqs

Common forum questions:

- “How do I assign a Video SDK license to a user?”
- “Why does Video SDK feature X not work on this account?”

## What to Ask

- Is the account enabled for Video SDK?
- Which plan is the account on, and which entitlements are enabled?
- Does the app use UI Toolkit features that require paid add-ons (recording, phone, captions, etc.)?
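
The questions above can be sketched as a small triage helper that turns the answers into follow-up items. This is a minimal sketch, not a Zoom API: the `triage` function, its parameters, and the entitlement labels are hypothetical, and the inputs are assumed to come from the account admin's answers.

```python
def triage(video_sdk_enabled, enabled_entitlements, required_entitlements):
    """Hypothetical helper: list account-side follow-ups from the admin's answers."""
    # If the account is not enabled, the add-on questions do not matter yet.
    if not video_sdk_enabled:
        return ["enable Video SDK on the account"]

    # Entitlements the app needs but the account does not have.
    missing = set(required_entitlements) - set(enabled_entitlements)
    return [f"missing entitlement: {name}" for name in sorted(missing)]


# Assumed labels for illustration; real plan and add-on names may differ.
follow_ups = triage(True, ["recording"], ["recording", "captions"])
print(follow_ups)
```

An empty result suggests that entitlements are not the cause, so the credentials or the app code are the next things to check.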

## Admin/Account Guidance

When the request is “assign license” or “enable feature”, the answer is typically to:

- confirm the account/admin configuration in the Zoom portal or Marketplace
- confirm that the SDK credentials come from the correct account

(This is often a configuration change, not a code change.)
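
One way to check which account the credentials belong to is to compare the SDK key inside the app's session token with the key shown for the intended account. The sketch below assumes the app authenticates with a JWT whose payload carries the SDK key in an `app_key` claim (verify the claim name against the current Video SDK auth docs). The helper names and key values are hypothetical.

```python
import base64
import json


def read_jwt_payload(token):
    """Hypothetical helper: decode a JWT payload WITHOUT verifying its signature."""
    segment = token.split(".")[1]
    # JWT segments drop base64 padding; restore it before decoding.
    segment += "=" * (-len(segment) % 4)
    return json.loads(base64.urlsafe_b64decode(segment))


def token_uses_key(token, expected_sdk_key):
    """Hypothetical helper: True if the token names the expected SDK key."""
    # Assumption: the SDK key is stored in the "app_key" claim.
    return read_jwt_payload(token).get("app_key") == expected_sdk_key


# Build a dummy token with a made-up key; header and signature are placeholders.
payload = json.dumps({"app_key": "EXAMPLE_KEY_A"}).encode()
segment = base64.urlsafe_b64encode(payload).decode().rstrip("=")
demo_token = f"header.{segment}.signature"

print(token_uses_key(demo_token, "EXAMPLE_KEY_A"))  # True
print(token_uses_key(demo_token, "EXAMPLE_KEY_B"))  # False
```

Because the signature is not verified, this is a diagnostic only and needs no SDK secret. A mismatch suggests the app is configured with another account's credentials.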

