---
title: "Video SDK Session Lifecycle (Join, Stream, Render, Leave)"
---

# Video SDK Session Lifecycle (Join, Stream, Render, Leave)

Many “video not showing” and “audio not starting” reports trace back to calling SDK APIs out of order.

## Canonical Order

1. Create the client
2. Call `init` and wait for it to complete
3. Call `join` and wait for it to complete
4. Get the stream (`getMediaStream`), only after `join`
5. Start audio/video and render in response to events
6. Leave the session and clean up
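
The order above can be sketched as one async function. This is a minimal sketch, not the SDK's own types: `VideoClientLike`, `AvStreamLike`, and `startSession` are hypothetical, and the method names `startAudio`, `startVideo`, and `leave`, the argument lists, and the `"en-US"` / `"Global"` values are assumptions to check against your SDK version.

```typescript
// Hypothetical minimal shapes; method names and arguments are assumptions.
interface AvStreamLike {
  startAudio(): Promise<unknown>;
  startVideo(): Promise<unknown>;
}

interface VideoClientLike {
  init(language: string, dependentAssets: string): Promise<unknown>;
  join(topic: string, token: string, userName: string): Promise<unknown>;
  getMediaStream(): AvStreamLike;
  leave(): Promise<unknown>;
}

// Hypothetical helper: runs the startup steps in order and returns a leave function.
async function startSession(
  createClient: () => VideoClientLike,
  topic: string,
  token: string,
  userName: string,
): Promise<() => Promise<void>> {
  const client = createClient(); // 1. create
  await client.init("en-US", "Global"); // 2. init (assumed arguments)
  await client.join(topic, token, userName); // 3. join

  try {
    const stream = client.getMediaStream(); // 4. only after join has resolved
    await stream.startAudio(); // 5. start local media
    await stream.startVideo();
  } catch (err) {
    // Already joined at this point, so leave before reporting the failure.
    await client.leave();
    throw err;
  }

  // 6. the caller invokes this when the user exits
  return async () => {
    await client.leave();
  };
}
```

Awaiting each step is what enforces the order. In a real page you may need to start audio from a click handler instead, since browsers can block audio that starts without a user gesture.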

## Common Gotcha: `getMediaStream()` Timing

On Web, `client.getMediaStream()` is only valid after `join` has completed. Wait for `join` to resolve before calling it; starting the join is not enough.
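
One way to surface this mistake early is to fetch the stream in a single place and fail loudly on early access. A minimal sketch follows; `JoinableClient` and `SessionStream` are hypothetical names, and the `join` argument list is an assumption.

```typescript
// Hypothetical minimal client shape; the join arguments are assumed.
interface JoinableClient<S> {
  join(topic: string, token: string, userName: string): Promise<unknown>;
  getMediaStream(): S;
}

// Hypothetical wrapper that exposes the stream only after join has resolved.
class SessionStream<S> {
  private readonly client: JoinableClient<S>;
  private stream: S | undefined;

  constructor(client: JoinableClient<S>) {
    this.client = client;
  }

  async join(topic: string, token: string, userName: string): Promise<void> {
    await this.client.join(topic, token, userName);
    // Reached only if join succeeded.
    this.stream = this.client.getMediaStream();
  }

  get(): S {
    if (this.stream === undefined) {
      throw new Error("Media stream requested before join completed");
    }
    return this.stream;
  }

  // Call after leaving so a stale stream is not reused.
  reset(): void {
    this.stream = undefined;
  }
}
```

UI code then calls `get()` rather than `client.getMediaStream()`, so an ordering bug shows up as an explicit error instead of missing video or audio.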

## Rendering Is Event-Driven

Make sure you:

- listen for participant join/leave events
- listen for peer video state changes
- attach a peer's video element when the peer starts video, and detach it when the peer stops
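
These three rules can be wired together as in this minimal sketch. The event names (`user-added`, `user-removed`, `peer-video-state-change`), their payload fields (`userId`, `bVideoOn`, `action`), and the `attachVideo` / `detachVideo` signatures are assumptions to confirm against your SDK version; `wireRendering`, `mount`, and the interfaces are hypothetical.

```typescript
// Hypothetical minimal shapes; event names, payloads, and signatures are assumed.
interface Removable {
  remove(): void;
}

interface RenderStream<E> {
  attachVideo(userId: number, quality: number): Promise<E>;
  detachVideo(userId: number): Promise<unknown>;
}

interface EventClient {
  on(event: "user-added", cb: (users: { userId: number; bVideoOn: boolean }[]) => void): void;
  on(event: "user-removed", cb: (users: { userId: number }[]) => void): void;
  on(
    event: "peer-video-state-change",
    cb: (payload: { action: "Start" | "Stop"; userId: number }) => void,
  ): void;
}

// Hypothetical helper; the returned function waits for work queued so far.
function wireRendering<E extends Removable>(
  client: EventClient,
  stream: RenderStream<E>,
  mount: (element: E) => void,
  quality: number,
): () => Promise<void> {
  const shown = new Map<number, E>();
  let queue: Promise<void> = Promise.resolve();

  // Run tasks one at a time so a Stop never overtakes a pending attach.
  const enqueue = (task: () => Promise<void>): void => {
    queue = queue.then(task).catch((err) => console.error("render failed", err));
  };

  const show = (userId: number): void =>
    enqueue(async () => {
      if (shown.has(userId)) return; // already rendered
      const element = await stream.attachVideo(userId, quality);
      shown.set(userId, element);
      mount(element);
    });

  const hide = (userId: number): void =>
    enqueue(async () => {
      const element = shown.get(userId);
      if (element === undefined) return; // nothing to detach
      shown.delete(userId);
      element.remove();
      await stream.detachVideo(userId);
    });

  client.on("user-added", (users) =>
    users.filter((u) => u.bVideoOn).forEach((u) => show(u.userId)),
  );
  client.on("user-removed", (users) => users.forEach((u) => hide(u.userId)));
  client.on("peer-video-state-change", ({ action, userId }) =>
    action === "Start" ? show(userId) : hide(userId),
  );

  return () => queue;
}
```

Tracking rendered peers in a map makes repeated events harmless. Peers whose video was already on before you joined may not produce a start event, so it is worth checking the participant list once after `join` as well.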

## UI Toolkit Notes

If you use the UI Toolkit:

- let the Toolkit manage most of the lifecycle and rendering
- when you need custom behavior (e.g., snapshots, screen-share detection), confirm whether the Toolkit exposes it or whether you must call the underlying SDK APIs

