# Video SDK Token Contract Test Spec

## Purpose

Define a single backend token contract and validation sequence shared by the Android, iOS, macOS, and Unity clients.

## Contract inputs

| Field | Required | Description |
| --- | --- | --- |
| `sessionName` | Yes | Session/topic identifier used for join |
| `userName` | Yes | Display name in session |
| `roleType` | Optional | Requested role, mapped to the role/permission claims in the token |
| `expirationSeconds` | Optional | Token TTL override in seconds, limited to the policy window |
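
A minimal sketch of how a backend might validate these inputs. The function name, the TTL bounds, the default values, the allowed `roleType` values, and the error shape are assumptions for illustration; replace them with your own policy.

```python
# Assumed policy values (hypothetical, not defined by this spec).
MIN_TTL_SECONDS = 1800
MAX_TTL_SECONDS = 7200
DEFAULT_TTL_SECONDS = 3600
ALLOWED_ROLES = {0, 1}
DEFAULT_ROLE = 0


def validate_token_request(body: dict) -> tuple:
    """Hypothetical helper: return (normalized_request, errors)."""
    errors = []

    # Required fields must be non-empty strings.
    for field in ("sessionName", "userName"):
        value = body.get(field)
        if not isinstance(value, str) or not value.strip():
            errors.append({"field": field, "reason": "required non-empty string"})

    # `type(...) is int` rejects booleans, which isinstance() would accept.
    role = body.get("roleType", DEFAULT_ROLE)
    if type(role) is not int or role not in ALLOWED_ROLES:
        errors.append({"field": "roleType", "reason": "unsupported role"})

    ttl = body.get("expirationSeconds", DEFAULT_TTL_SECONDS)
    if type(ttl) is not int or not MIN_TTL_SECONDS <= ttl <= MAX_TTL_SECONDS:
        errors.append({"field": "expirationSeconds", "reason": "outside policy window"})

    if errors:
        return None, errors
    return {
        "sessionName": body["sessionName"],
        "userName": body["userName"],
        "roleType": role,
        "expirationSeconds": ttl,
    }, []
```

The sketch rejects an out-of-window TTL instead of clamping it, so a misconfigured client fails visibly rather than receiving a different lifetime than it requested.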

## Contract output

| Field | Required | Description |
| --- | --- | --- |
| `token` | Yes | Short-lived Video SDK JWT |
| `expiresAt` | Yes | Absolute expiration timestamp |
| `sessionName` | Yes | Echoed join session identifier |
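
One way to build this response is sketched below using only the standard library. The HS256 algorithm, the claim names (`app_key`, `tpc`, `role_type`, `version`), the ISO 8601 format for `expiresAt`, and the helper names are assumptions; check the claim set against the Video SDK documentation for your version.

```python
import base64
import hashlib
import hmac
import json
import time
from datetime import datetime, timezone


def b64url(raw: bytes) -> str:
    """Base64url-encode without padding, as JWT segments require."""
    return base64.urlsafe_b64encode(raw).rstrip(b"=").decode("ascii")


def issue_token(sdk_key, sdk_secret, session_name, role_type, ttl_seconds, now=None):
    """Hypothetical helper: sign a JWT and return the contract output fields."""
    iat = int(time.time()) if now is None else now
    exp = iat + ttl_seconds
    header = {"alg": "HS256", "typ": "JWT"}  # assumed signing algorithm
    # Assumed claim names; verify them for your SDK version.
    claims = {
        "app_key": sdk_key,
        "tpc": session_name,
        "role_type": role_type,
        "version": 1,
        "iat": iat,
        "exp": exp,
    }
    signing_input = ".".join(
        b64url(json.dumps(part, separators=(",", ":")).encode("utf-8"))
        for part in (header, claims)
    )
    signature = hmac.new(
        sdk_secret.encode("utf-8"), signing_input.encode("ascii"), hashlib.sha256
    ).digest()
    return {
        "token": f"{signing_input}.{b64url(signature)}",
        # Assumed format: ISO 8601 in UTC, derived from the `exp` claim.
        "expiresAt": datetime.fromtimestamp(exp, tz=timezone.utc).isoformat(),
        "sessionName": session_name,
    }
```

Deriving `expiresAt` from the same value as the `exp` claim keeps the two from drifting apart. A production service would normally use a maintained JWT library instead of hand-rolled signing.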

## Required backend assertions

1. Signing uses `ZOOM_VIDEO_SDK_KEY` and `ZOOM_VIDEO_SDK_SECRET` from server config.
2. The token TTL is short and within the policy window.
3. The response does not expose secret material.
4. Invalid input returns a 4xx status with a structured error payload.
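
These assertions can be sketched as two contract checks that a backend test might run. HS256 signing, the `app_key` claim, the top-level `errors` list, and the function names are assumptions rather than part of the contract.

```python
import base64
import hashlib
import hmac
import json


def b64url_decode(segment: str) -> bytes:
    """Restore the stripped padding, then base64url-decode."""
    return base64.urlsafe_b64decode(segment + "=" * (-len(segment) % 4))


def check_success_response(body, sdk_key, sdk_secret, max_ttl_seconds):
    """Hypothetical check for assertions 1-3; returns the failed check names."""
    failures = []
    header, payload, signature = body["token"].split(".")
    claims = json.loads(b64url_decode(payload))

    # 1. Recompute the signature (assumed HS256) and compare the key claim.
    expected = hmac.new(
        sdk_secret.encode("utf-8"), f"{header}.{payload}".encode("ascii"), hashlib.sha256
    ).digest()
    signed_ok = hmac.compare_digest(expected, b64url_decode(signature))
    if not signed_ok or claims.get("app_key") != sdk_key:  # assumed claim name
        failures.append("signing")

    # 2. The TTL must be positive and no longer than the policy maximum.
    if not 0 < claims["exp"] - claims["iat"] <= max_ttl_seconds:
        failures.append("ttl")

    # 3. JWT claims are encoded, not encrypted, so search them as well.
    if sdk_secret in json.dumps([body, claims], ensure_ascii=False):
        failures.append("secret_exposure")
    return failures


def check_error_response(status, body):
    """Hypothetical check for assertion 4; assumes a non-empty `errors` list."""
    errors = body.get("errors") if isinstance(body, dict) else None
    return 400 <= status < 500 and isinstance(errors, list) and len(errors) > 0
```

In a test run, pass the values of `ZOOM_VIDEO_SDK_KEY` and `ZOOM_VIDEO_SDK_SECRET` from the test environment. The substring search catches only a verbatim leak of the secret, not an encoded copy.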

## Client-side smoke test (all platforms)

1. Request a token using the same `sessionName` pattern on every platform and a unique `userName` per client.
2. Join the session using the returned token.
3. Confirm that the join success callback/event fires.
4. Start local media and verify that the participant state event fires.
5. Leave the session and verify that the cleanup callback/event fires.
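
Because callback names differ by platform, one possible approach is to have each client log normalized event names and check their order in a shared harness. The event names, the naming patterns, and the helpers below are hypothetical and are not SDK identifiers.

```python
import uuid

# Hypothetical normalized names; each client maps its SDK callbacks to these.
EXPECTED_EVENTS = (
    "token_received",
    "join_succeeded",
    "participant_state_changed",
    "session_cleaned_up",
)


def build_token_request(run_id: str, platform: str) -> dict:
    """Use an assumed shared session pattern and a unique user name."""
    return {
        "sessionName": f"smoke-{run_id}",
        "userName": f"{platform}-{uuid.uuid4().hex[:8]}",
    }


def first_missing_event(event_log):
    """Return the first expected event not seen in order, or None on success."""
    remaining = iter(event_log)
    for expected in EXPECTED_EVENTS:
        # `in` consumes the iterator, so later events must follow earlier ones.
        if expected not in remaining:
            return expected
    return None
```

The check tolerates extra events between the expected ones, and the returned name points to the first smoke test step that did not complete.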

## Failure diagnostics

- `join failed/auth` on one platform only:
  - compare claim payload handling and SDK versions between the failing platform and a working one.
- `token expired` immediately after issuance:
  - check server clock drift and the TTL config.
- `works native, fails Unity`:
  - confirm that this version of the Unity wrapper supports the same join flow and token claims as the native SDKs.
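
The first two diagnostics can be approximated by decoding the token payload without verifying it. This sketch assumes a freshly issued token with `iat` and `exp` claims and a trusted reference clock; the helper names and the 60-second drift tolerance are hypothetical.

```python
import base64
import json


def decode_claims(token: str) -> dict:
    """Decode the JWT payload for debugging only; the signature is not checked."""
    payload = token.split(".")[1]
    return json.loads(base64.urlsafe_b64decode(payload + "=" * (-len(payload) % 4)))


def diff_claims(token_a, token_b, ignore=("iat", "exp")):
    """Hypothetical helper: map each differing claim to its (a, b) values."""
    a, b = decode_claims(token_a), decode_claims(token_b)
    keys = (a.keys() | b.keys()) - set(ignore)
    return {k: (a.get(k), b.get(k)) for k in sorted(keys) if a.get(k) != b.get(k)}


def diagnose_expiry(token, reference_now, drift_tolerance=60):
    """Hypothetical helper: flag clock drift and TTL problems on a fresh token."""
    claims = decode_claims(token)
    findings = []
    # A fresh token's `iat` should be close to the trusted time (assumed tolerance).
    if abs(claims["iat"] - reference_now) > drift_tolerance:
        findings.append("clock_drift")
    # A zero or negative lifetime points at the TTL config.
    if claims["exp"] <= claims["iat"]:
        findings.append("ttl_config")
    return findings
```

If `diff_claims` reports no unexpected differences between a working and a failing platform, the SDK or wrapper version is the more likely cause. Avoid writing live tokens to shared logs while debugging.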
