---
title: "Video SDK Triage Intake (What to Ask First)"
---

# Video SDK Triage Intake (What to Ask First)

Use this checklist when someone reports “Video SDK isn’t working” without enough context to diagnose the problem.

## 1) Platform + UI Choice

- Platform: `web` | `react-native` | `flutter` | `ios` | `android` | `windows` | `linux`
- UI approach:
  - **UI Toolkit** (`@zoom/videosdk-zoom-ui-toolkit`)
  - **Custom UI** (direct SDK APIs)

## 2) Session Basics (Copy/Paste)

- `topic` / `sessionName` (must match exactly across joiners)
- `userName`
- `password` / `sessionPasscode` (if used)
- SDK version + UI Toolkit version (if applicable)
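
Session names that look identical in a chat message can still differ in whitespace, case, or a single character. A minimal sketch for comparing the values pasted by two joiners is below. `describeMismatch` is a hypothetical helper, not an SDK API; it only reports string differences and makes no assumption about how the SDK normalizes names.

```typescript
// Hypothetical helper (not part of the SDK): explains how two pasted
// session names differ, or returns null when they are identical.
function describeMismatch(a: string, b: string): string | null {
  if (a === b) return null;
  if (a.trim() === b.trim()) return "differs only in leading/trailing whitespace";
  if (a.toLowerCase() === b.toLowerCase()) return "differs only in letter case";

  // Otherwise, find the first position where the two strings diverge.
  let i = 0;
  while (i < a.length && i < b.length && a.charAt(i) === b.charAt(i)) i++;

  // JSON.stringify quotes the character; a missing character shows as "".
  const left = JSON.stringify(a.charAt(i));
  const right = JSON.stringify(b.charAt(i));
  return `first differs at index ${i}: ${left} vs ${right}`;
}
```

For example, `describeMismatch("team-a", "team_a")` returns `first differs at index 4: "-" vs "_"`.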

## 3) Auth (Signature/JWT)

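- Confirm the signature/JWT is generated **server-side**, so the signing secret never ships in client code
- If joins fail, check whether the token has expired and whether the signing server's clock is skewed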
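
One way to check expiry and skew is to decode the token payload and compare its timestamps against a clock you trust. This is a minimal sketch, assuming the token carries the standard JWT `iat` and `exp` claims (seconds since the Unix epoch). The helper names and the 60-second tolerance are hypothetical, and the code does not verify the signature.

```typescript
// Assumption: the token uses the standard JWT `iat` and `exp` claims.
interface TokenTimes {
  iat?: number;
  exp?: number;
}

// Hypothetical helper: decodes the payload segment only (no signature check).
function decodePayload(jwt: string): TokenTimes {
  const parts = jwt.split(".");
  if (parts.length !== 3) throw new Error("expected header.payload.signature");

  // Convert base64url to base64 and restore the padding.
  let b64 = parts[1].replace(/-/g, "+").replace(/_/g, "/");
  while (b64.length % 4 !== 0) b64 += "=";

  // atob yields one character per byte; decode those bytes as UTF-8 JSON.
  const binary = atob(b64);
  const bytes = new Uint8Array(binary.length);
  for (let i = 0; i < binary.length; i++) bytes[i] = binary.charCodeAt(i);
  return JSON.parse(new TextDecoder().decode(bytes));
}

// Hypothetical helper: lists timing problems relative to `nowSeconds`.
// The 60-second default tolerance is an illustrative assumption.
function checkTokenTimes(jwt: string, nowSeconds: number, toleranceSeconds = 60): string[] {
  const { iat, exp } = decodePayload(jwt);
  if (typeof iat !== "number" || typeof exp !== "number") {
    return ["missing numeric iat or exp"];
  }

  const problems: string[] = [];
  if (exp <= iat) problems.push("exp is not after iat");
  if (exp <= nowSeconds) problems.push("token expired");
  if (iat > nowSeconds + toleranceSeconds) problems.push("iat is in the future");
  return problems;
}
```

Call it as `checkTokenTimes(token, Math.floor(Date.now() / 1000))` on a machine with a synchronized clock. An `iat` in the future suggests either a fast clock on the signing server or timestamps written in milliseconds instead of seconds.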

## 4) Symptom Bucket

- Join fails
- Video not rendering / self-view is black (often caused by browser/device permissions or lifecycle calls made out of order)
- Audio not starting / audio route changes
- Screen share issues
- Performance, latency, or freezing (behavior differs by browser, so note which one)
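
For a black self-view on `web`, it can help to rule out permissions and devices before looking at lifecycle ordering. The sketch below opens the camera through the browser's standard `getUserMedia` call, outside the SDK, and maps the error name to a likely cause. `probeCamera`, `explainMediaError`, and the hint strings are hypothetical, and the hints are heuristics rather than definitive diagnoses.

```typescript
// Minimal shape of the stream this probe needs.
interface StreamLike {
  getTracks(): { stop(): void }[];
}
type GetUserMedia = (constraints: { video: boolean }) => Promise<StreamLike>;

// Hypothetical helper: maps getUserMedia error names to heuristic hints.
function explainMediaError(name: string): string {
  switch (name) {
    case "NotAllowedError":
      return "permission denied by the user, browser, or page policy";
    case "NotFoundError":
      return "no camera found";
    case "NotReadableError":
      return "camera could not be opened (possibly in use elsewhere)";
    case "TypeError":
      return "media API unavailable (page may not be a secure context)";
    default:
      return `unrecognized error: ${name}`;
  }
}

// Hypothetical helper: opens the camera once, then releases it.
async function probeCamera(getUserMedia: GetUserMedia): Promise<string> {
  try {
    const stream = await getUserMedia({ video: true });
    // Stop every track so the probe does not keep holding the camera.
    stream.getTracks().forEach((track) => track.stop());
    return "camera opened";
  } catch (err) {
    return explainMediaError((err as Error).name);
  }
}
```

In the affected page, run `probeCamera((c) => navigator.mediaDevices.getUserMedia(c)).then(console.log)`. If it reports `camera opened`, permissions are a less likely cause and call ordering is the next thing to ask about.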

## 5) Logs + Minimal Repro

- Minimal reproduction steps
- SDK logs (see `general/references/sdk-logs-troubleshooting.md`)
- Web: browser + OS + console errors + whether `SharedArrayBuffer` (SAB) is available and `crossOriginIsolated` is `true` (if relevant)
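
The web details can be collected in one step so the reporter pastes exact values. A minimal sketch using standard browser globals follows; `snapshotEnvironment` and its output field names are hypothetical, not an SDK API.

```typescript
// Only the standard browser globals this snapshot reads.
interface BrowserGlobals {
  navigator?: { userAgent: string };
  isSecureContext?: boolean;
  crossOriginIsolated?: boolean;
  SharedArrayBuffer?: unknown;
}

// Hypothetical helper: gathers the values worth pasting into a report.
function snapshotEnvironment(g: BrowserGlobals) {
  return {
    // The user agent string is a rough indicator of browser and OS.
    userAgent: g.navigator ? g.navigator.userAgent : "unknown",
    isSecureContext: g.isSecureContext === true,
    crossOriginIsolated: g.crossOriginIsolated === true,
    // True only when the constructor is exposed to the page.
    sharedArrayBuffer: typeof g.SharedArrayBuffer === "function",
  };
}
```

Run `console.log(JSON.stringify(snapshotEnvironment(window), null, 2))` in the affected page. If `crossOriginIsolated` is `false`, check whether the page is served with `Cross-Origin-Opener-Policy: same-origin` and `Cross-Origin-Embedder-Policy: require-corp` (or `credentialless`, where supported).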

