# Video SDK - Troubleshooting

Common issues and solutions for the Zoom Video SDK.

## Overview

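This guide covers session join, video, and audio problems on all Video SDK platforms, plus issues specific to the web. Each table maps a symptom to a possible cause and a fix.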

## Common Issues

### Join Session Failed

| Error | Possible Cause | Solution |
|-------|----------------|----------|
| Invalid signature | JWT is malformed or expired | Regenerate the signature server-side |
| Session not found | Topic mismatch | Verify that the topic used to join matches the session topic exactly |
| Auth failed | Invalid SDK credentials | Check the SDK Key and SDK Secret used to sign the JWT |
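
The first two causes can often be ruled out by decoding the JWT before joining. Here is a minimal sketch, assuming the token carries the topic in a `tpc` claim and the expiry in a standard `exp` claim (seconds since the Unix epoch). The `diagnoseJoinToken` helper is hypothetical, not part of the SDK.

```typescript
// Assumption: the topic is stored in `tpc` and the expiry in `exp`.
interface SessionClaims {
  tpc?: unknown;
  exp?: unknown;
}

// Decodes the base64url payload segment; returns null if it is not a JSON object.
function decodeClaims(segment: string): SessionClaims | null {
  try {
    let base64 = segment.replace(/-/g, "+").replace(/_/g, "/");
    while (base64.length % 4 !== 0) base64 += "=";
    const bytes = Uint8Array.from(atob(base64), (c) => c.charCodeAt(0));
    const parsed = JSON.parse(new TextDecoder().decode(bytes));
    return typeof parsed === "object" && parsed !== null ? parsed : null;
  } catch {
    return null;
  }
}

// Hypothetical helper: lists problems found in the token. Does NOT verify the signature.
function diagnoseJoinToken(
  token: string,
  topic: string,
  nowSeconds: number = Math.floor(Date.now() / 1000),
): string[] {
  const parts = token.split(".");
  if (parts.length !== 3) return ["malformed"];

  const claims = decodeClaims(parts[1]);
  if (claims === null) return ["malformed"];

  const problems: string[] = [];
  // A missing or non-numeric `exp` is reported the same way as a past one.
  if (typeof claims.exp !== "number" || claims.exp <= nowSeconds) {
    problems.push("expired");
  }
  if (claims.tpc !== topic) problems.push("topic mismatch");
  return problems;
}
```

An empty result does not prove the token is valid: a token signed with the wrong SDK Secret still decodes cleanly, and the secret should stay on the server.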

**Note:** Error code 0 often means success rather than failure. Check the SDK's enum values before treating it as an error.
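
A truthiness check such as `if (!code)` would misread 0 as a failure. The sketch below compares against a named value instead; the `SdkResult` names and numbers are hypothetical placeholders for the enum on your platform.

```typescript
// Hypothetical values: replace with the enum shipped with your SDK version.
const SdkResult = {
  Success: 0,
  Failure: 1,
} as const;

// Compares against the named success value instead of relying on truthiness.
function isSuccess(code: number): boolean {
  return code === SdkResult.Success;
}
```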

### No Video

| Issue | Possible Cause | Solution |
|-------|----------------|----------|
| Black screen | Camera permission denied | Request camera permission |
| Video not starting | Camera in use by another app | Close other apps that are using the camera |
| Poor quality | Limited bandwidth | Check the network connection |
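
On the web, a denied permission and a busy camera can usually be told apart by probing the camera with the browser's `getUserMedia` API, independently of the SDK. This is a minimal sketch, assuming a secure browser context; `checkCamera` and `describeCameraError` are hypothetical helper names.

```typescript
// Hypothetical helper: maps getUserMedia error names to likely causes.
function describeCameraError(errorName: string): string {
  switch (errorName) {
    case "NotAllowedError":
      return "permission denied";
    case "NotReadableError":
      return "camera in use or hardware error";
    case "NotFoundError":
      return "no camera found";
    default:
      return `unexpected error: ${errorName}`;
  }
}

// Hypothetical helper: opens the camera briefly and reports the outcome.
async function checkCamera(): Promise<string> {
  try {
    const probe = await navigator.mediaDevices.getUserMedia({ video: true });
    // Release the camera so the SDK can acquire it afterwards.
    probe.getTracks().forEach((track) => track.stop());
    return "ok";
  } catch (err) {
    return describeCameraError(err instanceof Error ? err.name : "UnknownError");
  }
}
```

Calling `checkCamera()` before starting video also triggers the browser's permission prompt if the user has not answered it yet.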

### No Audio

| Issue | Possible Cause | Solution |
|-------|----------------|----------|
| Can't hear others | Audio not started | Call `startAudio()` |
| Others can't hear me | Microphone permission denied | Request microphone permission |
| Echo | Microphone picking up speaker output | Use headphones |
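
One way to separate the first two causes on the web is to check the microphone before calling `startAudio()`. The sketch below assumes `startAudio()` lives on a media stream object and returns a promise; that shape, the `SdkAudioStream` interface, and the helper names are assumptions, so confirm them against your platform's SDK reference.

```typescript
// Assumption: minimal shape of the SDK object that exposes startAudio().
interface SdkAudioStream {
  startAudio(): Promise<unknown>;
}

type AudioOutcome = "started" | "mic-unavailable" | "start-failed";

// Prompts for microphone access, then releases the device right away.
async function requestMicrophone(): Promise<void> {
  const probe = await navigator.mediaDevices.getUserMedia({ audio: true });
  probe.getTracks().forEach((track) => track.stop());
}

// Hypothetical helper: reports which step failed.
async function startAudioWithChecks(
  sdkStream: SdkAudioStream,
  requestMic: () => Promise<void> = requestMicrophone,
): Promise<AudioOutcome> {
  try {
    await requestMic();
  } catch {
    return "mic-unavailable";
  }
  try {
    await sdkStream.startAudio();
    return "started";
  } catch {
    return "start-failed";
  }
}
```

Browsers commonly block audio playback until the user interacts with the page, so it is safer to call this from a click handler than on page load.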

### Web-Specific Issues

| Issue | Possible Cause | Solution |
|-------|----------------|----------|
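| `SharedArrayBuffer` error | Missing cross-origin isolation headers | Add the `Cross-Origin-Opener-Policy` (COOP) and `Cross-Origin-Embedder-Policy` (COEP) response headers |
| WebRTC issues | Browser incompatibility | Check that the browser and its version are supported |
| Performance issues | Too many video streams | Reduce the number of participants or the video resolution |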
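
Browsers expose `SharedArrayBuffer` to pages that are cross-origin isolated, which depends on the COOP and COEP headers sent with the page. Here is a minimal sketch that reports which of the two is missing or misconfigured; `missingIsolationHeaders` is a hypothetical helper, and accepting `credentialless` assumes the target browsers support that value.

```typescript
// Matches the get() method of the Fetch API Headers object.
interface HeaderSource {
  get(name: string): string | null;
}

// Accepted values per header. Assumption: target browsers support "credentialless".
const ISOLATION_HEADERS: Record<string, string[]> = {
  "Cross-Origin-Opener-Policy": ["same-origin"],
  "Cross-Origin-Embedder-Policy": ["require-corp", "credentialless"],
};

// Hypothetical helper: returns the headers that are absent or have another value.
function missingIsolationHeaders(headers: HeaderSource): string[] {
  return Object.keys(ISOLATION_HEADERS).filter((headerName) => {
    // Drop parameters such as `; report-to="..."` before comparing.
    const value = (headers.get(headerName) ?? "").split(";")[0].trim();
    return ISOLATION_HEADERS[headerName].indexOf(value) === -1;
  });
}
```

From the page itself, pass `(await fetch(location.href)).headers` to the helper, or read `window.crossOriginIsolated` for a direct yes/no answer. The page must also be served from a secure context such as HTTPS or `localhost`.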

## Collecting Logs

See [SDK Logs & Troubleshooting](../../general/references/sdk-logs-troubleshooting.md) for log collection.

## Getting Support

1. Collect the SDK logs
2. Note the SDK version and platform
3. Document the steps to reproduce the issue
4. Contact [Developer Support](https://devsupport.zoom.us/) with this information

## Resources

- **Developer forum**: https://devforum.zoom.us/
- **Support**: https://devsupport.zoom.us/
