# Video SDK UI Toolkit

Pre-built, low-code video chat UI powered by Zoom Video SDK.

## Overview

The Video SDK UI Toolkit provides ready-to-use video components so you don't have to build the UI from scratch. It is available for Web, iOS, and Android.

## Platform Availability

| Platform | UI Toolkit | Package/Repo |
|----------|-----------|--------------|
| **Web** | Yes | `@zoom/videosdk-zoom-ui-toolkit` |
| **iOS** | Yes | [zoom/videosdk-zoom-ui-toolkit-ios](https://github.com/zoom/videosdk-zoom-ui-toolkit-ios) |
| **Android** | Yes | [zoom/videosdk-uitoolkit-android-sample](https://github.com/zoom/videosdk-uitoolkit-android-sample) |
| React Native | No | Use SDK + custom UI |
| Flutter | No | Use SDK + custom UI |

## Web Installation

### npm

```bash
npm install @zoom/videosdk-zoom-ui-toolkit --save
```

```javascript
import uitoolkit from "@zoom/videosdk-zoom-ui-toolkit";
import "@zoom/videosdk-ui-toolkit/dist/videosdk-zoom-ui-toolkit.css";
```

### CDN

```html
<link rel="stylesheet" href="https://source.zoom.us/uitoolkit/2.3.5/videosdk-zoom-ui-toolkit.css" />
<script src="https://source.zoom.us/uitoolkit/2.3.5/videosdk-zoom-ui-toolkit.min.umd.js"></script>
<script>
  const uitoolkit = window.UIToolkit;
</script>
```
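
The stylesheet and script URLs both embed the version number, so the two can drift apart if only one is updated. A minimal sketch that builds both tags from a single version string is below. `loadUiToolkit` is a hypothetical helper, and it assumes that versions other than `2.3.5` follow the same URL pattern.

```javascript
// Hypothetical helper: inject the CDN stylesheet and script for one version.
// Assumption: other versions use the same URL layout as 2.3.5.
function loadUiToolkit(version = "2.3.5", doc = document) {
  const base = `https://source.zoom.us/uitoolkit/${version}`;

  // Add the stylesheet; the promise below does not wait for it.
  const link = doc.createElement("link");
  link.rel = "stylesheet";
  link.href = `${base}/videosdk-zoom-ui-toolkit.css`;
  doc.head.appendChild(link);

  // Resolve with window.UIToolkit once the UMD bundle has executed.
  return new Promise((resolve, reject) => {
    const script = doc.createElement("script");
    script.src = `${base}/videosdk-zoom-ui-toolkit.min.umd.js`;
    script.onload = () => resolve(doc.defaultView.UIToolkit);
    script.onerror = () => reject(new Error(`Failed to load ${script.src}`));
    doc.head.appendChild(script);
  });
}
```

In the browser, `const uitoolkit = await loadUiToolkit();` then takes the place of the static tags.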

### Angular

Add CSS to `angular.json`:
```json
"styles": [
  "node_modules/@zoom/videosdk-ui-toolkit/dist/videosdk-zoom-ui-toolkit.css"
]
```

## Quick Start

```html
<div id="sessionContainer"></div>
```

```javascript
import uitoolkit from "@zoom/videosdk-zoom-ui-toolkit";
import "@zoom/videosdk-ui-toolkit/dist/videosdk-zoom-ui-toolkit.css";

const config = {
  videoSDKJWT: "your-jwt-token",
  sessionName: "SessionA",
  userName: "UserA",
  sessionPasscode: "abc123",
  featuresOptions: {
    preview: true,
    video: true,
    audio: true,
    share: true,
    chat: true,
    users: true,
    settings: true,
    leave: true,
  },
};

const sessionContainer = document.getElementById("sessionContainer");
uitoolkit.joinSession(sessionContainer, config);
```
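
The `videoSDKJWT` value above is a placeholder. A minimal sketch of filling it at runtime, assuming the token is signed by your own backend: `startSession`, the `/api/video-sdk-jwt` endpoint, and its `{ token }` response shape are hypothetical, so adapt them to your server.

```javascript
// Hypothetical helper: fetch a JWT from your backend, then join the session.
// Assumption: POST /api/video-sdk-jwt returns JSON shaped like { token: "..." }.
async function startSession(toolkit, container, session, fetchFn = fetch) {
  const { sessionName, userName, sessionPasscode } = session;

  const response = await fetchFn("/api/video-sdk-jwt", {
    method: "POST",
    headers: { "Content-Type": "application/json" },
    body: JSON.stringify({ sessionName, userName }),
  });
  if (!response.ok) {
    throw new Error(`JWT request failed with status ${response.status}`);
  }
  const { token } = await response.json();

  // Same config shape as the Quick Start, with the fetched token.
  const config = {
    videoSDKJWT: token,
    sessionName,
    userName,
    sessionPasscode,
    featuresOptions: { preview: true, video: true, audio: true, leave: true },
  };
  toolkit.joinSession(container, config);
  return config;
}
```

Signing on the server keeps the signing secret out of client code; the browser only ever sees the resulting token.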

## Feature Components

Turn each component on or off with its key in `featuresOptions`:

| Component | Description | Paid Plan? |
|-----------|-------------|------------|
| `preview` | Pre-session device selection, virtual background | No |
| `video` | Video layout for sending/receiving | No |
| `audio` | Audio button and controls | No |
| `share` | Screen sharing | No |
| `chat` | In-session chat | No |
| `users` | Participant list | No |
| `settings` | Device config, virtual background, stats | No |
| `viewMode` | Grid/speaker view options | No |
| `leave` | Leave/end session button | No |
| `invite` | Invite via link | No |
| `theme` | Theme color selection | No |
| `feedback` | Session feedback form | No |
| `troubleshoot` | Zoom Probe SDK troubleshooting | No |
| `subsession` | Breakout rooms button | No |
| `playback` | Media file playback | No |
| `recording` | Cloud recording | **Yes** |
| `phone` | Join by phone audio | **Yes** |
| `caption` | Live translations | **Yes** |
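
Because `recording`, `phone`, and `caption` need a paid plan, it can help to build `featuresOptions` from a list and switch those three off when the plan does not cover them. This is a minimal sketch: `buildFeaturesOptions` and `hasPaidPlan` are hypothetical names, and it assumes the boolean form used in the Quick Start, with `false` turning a component off.

```javascript
// Components marked as requiring a paid plan in the table above.
const PAID_FEATURES = new Set(["recording", "phone", "caption"]);

// Hypothetical helper: map requested component names to booleans.
// Assumption: `false` turns a component off.
function buildFeaturesOptions(requested, { hasPaidPlan = false } = {}) {
  const options = {};
  for (const name of requested) {
    // Free components are always on; paid ones only when the plan allows it.
    options[name] = hasPaidPlan || !PAID_FEATURES.has(name);
  }
  return options;
}

const featuresOptions = buildFeaturesOptions(["video", "audio", "recording"]);
// featuresOptions is { video: true, audio: true, recording: false }
```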

## React Example

```jsx
import uitoolkit from "@zoom/videosdk-zoom-ui-toolkit";
import "@zoom/videosdk-ui-toolkit/dist/videosdk-zoom-ui-toolkit.css";
import { useEffect, useRef } from "react";

function VideoSession({ jwt, sessionName, userName }) {
  const containerRef = useRef(null);
  
  useEffect(() => {
    const config = {
      videoSDKJWT: jwt,
      sessionName,
      userName,
      sessionPasscode: "abc123",
      featuresOptions: {
        video: true,
        audio: true,
        chat: true,
        users: true,
        leave: true,
      },
    };
    
    if (containerRef.current) {
      uitoolkit.joinSession(containerRef.current, config);
    }
    
    return () => {
      if (containerRef.current) {
        uitoolkit.closeSession(containerRef.current);
      }
    };
  }, [jwt, sessionName, userName]);
  
  return <div ref={containerRef} style={{ height: '600px' }} />;
}
```

## Event Listeners

```javascript
// Session events
uitoolkit.onSessionJoined(() => {
  console.log("Session joined");
});

uitoolkit.onSessionClosed(() => {
  console.log("Session closed");
});

// Unsubscribe
uitoolkit.offSessionJoined(callback);
uitoolkit.offSessionClosed(callback);
```
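
One way to keep each `on*` call paired with its `off*` call is to return a single unsubscribe function. `watchSession` is a hypothetical helper, and the sketch assumes the `off*` methods remove a handler when given the same function reference that was registered.

```javascript
// Hypothetical helper: subscribe to both session events at once.
// Assumption: off* removes the handler matching the given function reference.
function watchSession(toolkit, { onJoined, onClosed }) {
  toolkit.onSessionJoined(onJoined);
  toolkit.onSessionClosed(onClosed);

  // The closure keeps the original references for cleanup.
  return function unsubscribe() {
    toolkit.offSessionJoined(onJoined);
    toolkit.offSessionClosed(onClosed);
  };
}
```

The returned function fits naturally in a React effect cleanup or any other teardown hook.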

## Component Visibility Control

```javascript
// Hide all components
uitoolkit.hideAllComponents();

// Show/hide individual components
uitoolkit.showControlsComponent(container);
uitoolkit.hideControlsComponent(container);

uitoolkit.showChatComponent(container);
uitoolkit.hideChatComponent(container);

uitoolkit.showUsersComponent(container);
uitoolkit.hideUsersComponent(container);

uitoolkit.showSettingsComponent(container);
uitoolkit.hideSettingsComponent(container);
```
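
The show/hide pairs can be combined into a side panel that displays at most one of chat, users, or settings at a time. A minimal sketch, with one container per component; `createPanelSwitcher` is a hypothetical helper, not part of the toolkit.

```javascript
// Hypothetical helper: show at most one panel at a time.
// containers: { chat, users, settings }, one element per component.
function createPanelSwitcher(toolkit, containers) {
  const panels = {
    chat: {
      show: () => toolkit.showChatComponent(containers.chat),
      hide: () => toolkit.hideChatComponent(containers.chat),
    },
    users: {
      show: () => toolkit.showUsersComponent(containers.users),
      hide: () => toolkit.hideUsersComponent(containers.users),
    },
    settings: {
      show: () => toolkit.showSettingsComponent(containers.settings),
      hide: () => toolkit.hideSettingsComponent(containers.settings),
    },
  };
  let active = null;

  // Returns the name of the open panel, or null if none is open.
  return function toggle(name) {
    if (!panels[name]) throw new Error(`Unknown panel: ${name}`);

    const previous = active;
    if (previous) panels[previous].hide();

    // Toggling the open panel closes it; any other name opens that panel.
    active = previous === name ? null : name;
    if (active) panels[active].show();
    return active;
  };
}
```

Wiring `toggle("chat")` and `toggle("users")` to two buttons gives tab-like behavior without tracking state in each click handler.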

## Close Session

```javascript
// Pass the same container element that was given to joinSession
uitoolkit.closeSession(sessionContainer);
```

## Live Demo

- **With SharedArrayBuffer**: https://videosdk.dev/uitoolkit/
- **Without SharedArrayBuffer**: https://videosdk.dev/uitoolkit-no-sab/
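
Browsers generally expose `SharedArrayBuffer` only on cross-origin isolated pages, so a quick feature check can indicate which demo is closer to your own deployment. A minimal sketch to run on your page; `hasSharedArrayBuffer` and `matchingDemoUrl` are hypothetical helpers.

```javascript
// Hypothetical helper: true when the SharedArrayBuffer constructor is exposed.
function hasSharedArrayBuffer(env = globalThis) {
  return typeof env.SharedArrayBuffer === "function";
}

// Hypothetical helper: pick the demo that matches the current page.
function matchingDemoUrl(env = globalThis) {
  return hasSharedArrayBuffer(env)
    ? "https://videosdk.dev/uitoolkit/"
    : "https://videosdk.dev/uitoolkit-no-sab/";
}
```

Cross-origin isolation is typically enabled by serving the page with `Cross-Origin-Opener-Policy: same-origin` and `Cross-Origin-Embedder-Policy: require-corp`.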

## Sample Repositories

| Framework | Repository |
|-----------|------------|
| React | [zoom/videosdk-zoom-ui-toolkit-react-sample](https://github.com/zoom/videosdk-zoom-ui-toolkit-react-sample) |
| Angular | [zoom/videosdk-zoom-ui-toolkit-angular-sample](https://github.com/zoom/videosdk-zoom-ui-toolkit-angular-sample) |
| Vue.js | [zoom/videosdk-zoom-ui-toolkit-vuejs-sample](https://github.com/zoom/videosdk-zoom-ui-toolkit-vuejs-sample) |
| Vanilla JS | [zoom/videosdk-zoom-ui-toolkit-javascript-sample](https://github.com/zoom/videosdk-zoom-ui-toolkit-javascript-sample) |

## Resources

- **Official docs**: https://developers.zoom.us/docs/video-sdk/web/ui-toolkit/
- **npm package**: https://www.npmjs.com/package/@zoom/videosdk-zoom-ui-toolkit
- **GitHub**: https://github.com/zoom/videosdk-zoom-ui-toolkit-web
