# Video SDK Unity 5-Minute Preflight Runbook

Run these checks before starting deep debugging.

## Skill Doc Standard Note

- Skill entrypoint is `SKILL.md`.
- This runbook is an operational convention (recommended), not a required skill file.
- SDK/API names can drift between versions; validate current names against the official docs or raw docs (see Source Checkpoints) before release.

## 1) Confirm Integration Surface

- Confirm this is a Video SDK custom session flow for Unity (not Meeting SDK).
- Verify UI/state are driven by session events, not meeting semantics.
- Wrapper platforms require JS/native bridge synchronization checks.
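
One common bridge problem is a native callback arriving on a background thread and touching UI state directly. A minimal sketch of the usual queue-and-drain pattern, assuming callbacks can fire off the main thread (verify this for your wrapper version). `MainThreadDispatcher` is a hypothetical helper, written in Python to show the pattern only.

```python
import queue
import threading
from typing import Callable


class MainThreadDispatcher:
    """Hypothetical helper (not an SDK class): defers callbacks to the main loop."""

    def __init__(self) -> None:
        self._pending: "queue.Queue[Callable[[], None]]" = queue.Queue()

    def post(self, action: Callable[[], None]) -> None:
        # Safe to call from any thread; nothing runs yet.
        self._pending.put(action)

    def drain(self) -> int:
        # Call once per frame from the main loop (the only consumer).
        # Runs only what was queued at entry, so re-posting cannot block the frame.
        count = self._pending.qsize()
        for _ in range(count):
            self._pending.get_nowait()()
        return count


dispatcher = MainThreadDispatcher()
handled_on = []


def on_native_event() -> None:
    # Assumption: the native layer invokes this on its own thread.
    dispatcher.post(lambda: handled_on.append(threading.current_thread()))


worker = threading.Thread(target=on_native_event)
worker.start()
worker.join()
drained = dispatcher.drain()
```

In Unity, the equivalent is typically a `ConcurrentQueue<Action>` drained from a `MonoBehaviour`'s `Update()`.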

## 2) Confirm Required Credentials

- Video SDK app credentials (SDK Key/Secret) are stored server-side, not shipped in the Unity build.
- The session JWT is generated by the backend.
- Session fields (`sessionName`, `userName`, role type) are resolved before join.
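
A minimal sketch of backend token issuance, assuming HS256 signing and the claim names `app_key`, `tpc` (session name), `role_type` (1 = host, 0 = participant), `version`, `iat`, and `exp`. These claims, their values, and the two-hour lifetime are assumptions to validate against the official docs; `make_session_jwt` is a hypothetical function.

```python
import base64
import hashlib
import hmac
import json
import time
from typing import Optional


def _b64url(data: bytes) -> str:
    # JWT segments use unpadded URL-safe base64.
    return base64.urlsafe_b64encode(data).rstrip(b"=").decode("ascii")


def make_session_jwt(sdk_key: str, sdk_secret: str, session_name: str,
                     role_type: int, ttl_s: int = 7200,
                     now: Optional[int] = None) -> str:
    """Hypothetical server-side helper; the secret never leaves the backend."""
    if not session_name:
        raise ValueError("sessionName must be resolved before issuing a token")
    if role_type not in (0, 1):  # Assumed role values.
        raise ValueError("role type must be 0 or 1")

    iat = int(time.time()) if now is None else now
    header = {"alg": "HS256", "typ": "JWT"}
    # Assumed claim names; check them against the current docs.
    payload = {
        "app_key": sdk_key,
        "tpc": session_name,
        "role_type": role_type,
        "version": 1,
        "iat": iat,
        "exp": iat + ttl_s,
    }
    signing_input = ".".join(
        _b64url(json.dumps(part, separators=(",", ":")).encode("utf-8"))
        for part in (header, payload)
    )
    signature = hmac.new(sdk_secret.encode("utf-8"),
                         signing_input.encode("ascii"), hashlib.sha256).digest()
    return f"{signing_input}.{_b64url(signature)}"


# Placeholder credentials for illustration only.
token = make_session_jwt("demo-key", "demo-secret", "demo-session", 1, now=1000)
```

The client receives only the finished token, and it should join with the same `sessionName` that was signed into it.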

## 3) Confirm Lifecycle Order

1. Initialize the SDK client/context and register event listeners before joining, so early callbacks are not missed.
2. Fetch the session token generated by the backend.
3. Join the session and establish media streams.
4. Handle participant, media, and control events during the active session.
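
The order above can be enforced with a small guard that fails loudly on an out-of-order call instead of leaving a silent missed callback. This is a Python sketch of the idea; `LifecycleGuard` and the step labels are hypothetical and do not map to SDK method names.

```python
# Hypothetical step labels mirroring the lifecycle order.
STEPS = ("init", "register_listeners", "fetch_token",
         "join", "start_media", "handle_events")


class LifecycleError(RuntimeError):
    """Raised when a step runs out of order."""


class LifecycleGuard:
    def __init__(self) -> None:
        self._next = 0

    def advance(self, step: str) -> None:
        # Accept only the next expected step; state is unchanged on failure.
        expected = STEPS[self._next] if self._next < len(STEPS) else None
        if step != expected:
            raise LifecycleError(f"got {step!r}, expected {expected!r}")
        self._next += 1

    @property
    def complete(self) -> bool:
        return self._next == len(STEPS)


guard = LifecycleGuard()
guard.advance("init")
try:
    guard.advance("join")  # Listeners and token are not ready yet.
except LifecycleError as err:
    message = str(err)
```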

## 4) Confirm Event/State Handling

- Keep participant state keyed by user/session IDs.
- Reconcile subscribe/unsubscribe transitions for video, audio, and share streams so active subscriptions match what participants are publishing.
- Treat reconnect and device-change events as first-class state transitions.
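
One way to satisfy these checks is to track desired and actual subscriptions separately and diff them. A minimal sketch, using hypothetical event names (`stream_on`, `stream_off`, `user_left`, `device_changed`).

```python
from dataclasses import dataclass, field
from typing import Dict, List, Set, Tuple

# (session_id, user_id, stream kind such as "video", "audio", "share")
Sub = Tuple[str, str, str]


@dataclass
class SessionState:
    """Hypothetical state store; event names are not SDK callback names."""
    desired: Set[Sub] = field(default_factory=set)
    actual: Set[Sub] = field(default_factory=set)
    devices: Dict[str, str] = field(default_factory=dict)

    def apply(self, event: dict) -> None:
        kind = event["type"]
        if kind == "stream_on":
            self.desired.add((event["session"], event["user"], event["stream"]))
        elif kind == "stream_off":
            self.desired.discard((event["session"], event["user"], event["stream"]))
        elif kind == "user_left":
            key = (event["session"], event["user"])
            self.desired = {s for s in self.desired if s[:2] != key}
        elif kind == "device_changed":
            self.devices[event["device_kind"]] = event["device_id"]
        else:
            raise ValueError(f"unhandled event: {kind}")

    def reconcile(self) -> Tuple[List[Sub], List[Sub]]:
        # Return (to_subscribe, to_unsubscribe) and record them as applied.
        # Real code should update `actual` only after each call succeeds.
        to_add = sorted(self.desired - self.actual)
        to_drop = sorted(self.actual - self.desired)
        self.actual = set(self.desired)
        return to_add, to_drop


state = SessionState()
state.apply({"type": "stream_on", "session": "s1", "user": "u1", "stream": "video"})
first = state.reconcile()
```

Because the diff is recomputed from state, duplicate events produce no extra subscribe calls.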

## 5) Confirm Cleanup + Upgrade Posture

- Leave or end the session and release helper/client resources.
- Remove listeners to avoid duplicate callbacks on rejoin.
- Re-check SDK version compatibility before deploying updates.
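
Cleanup is easiest to keep correct when each teardown step is registered next to its setup step and runs even on errors. A minimal sketch, assuming a hypothetical `FakeClient` whose methods stand in for the real wrapper calls.

```python
from contextlib import ExitStack, contextmanager


class FakeClient:
    """Hypothetical stand-in that records calls; not the SDK API."""

    def __init__(self) -> None:
        self.listeners = []
        self.log = []

    def add_listener(self, listener) -> None:
        self.listeners.append(listener)

    def remove_listener(self, listener) -> None:
        self.listeners.remove(listener)
        self.log.append("remove_listener")

    def join(self) -> None:
        self.log.append("join")

    def leave(self) -> None:
        self.log.append("leave")

    def release_helpers(self) -> None:
        self.log.append("release_helpers")


@contextmanager
def session_scope(client: FakeClient, listener):
    # ExitStack runs callbacks in reverse order:
    # leave, then remove the listener, then release helpers.
    with ExitStack() as cleanup:
        cleanup.callback(client.release_helpers)
        client.add_listener(listener)
        cleanup.callback(client.remove_listener, listener)
        client.join()
        cleanup.callback(client.leave)
        yield client


client = FakeClient()
try:
    with session_scope(client, print):
        raise RuntimeError("simulated mid-session failure")
except RuntimeError:
    pass  # Teardown has already run at this point.
```

The listener is removed after leaving so that leave-related callbacks are still received. In C#, `try`/`finally` or `IDisposable` provides the same guarantee.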

## 6) Quick Probes

- Token issuance and the join flow succeed end-to-end at least once.
- Audio/video publish and subscribe operations complete with the expected callbacks.
- Leave/rejoin works without leaking listeners or stream state.
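
The leave/rejoin probe can be automated by counting callbacks per join and checking for leftover streams. A minimal sketch, assuming exactly one join callback per join; `StubClient` and `probe_rejoin` are hypothetical, and a real probe would wait for asynchronous callbacks.

```python
from typing import List


class StubClient:
    """Hypothetical synchronous adapter with optional simulated leaks."""

    def __init__(self, leak_listeners: bool = False,
                 leak_streams: bool = False) -> None:
        self.leak_listeners = leak_listeners
        self.leak_streams = leak_streams
        self.listeners = []
        self.active_streams = set()
        self.callback_count = 0

    def _on_join(self) -> None:
        self.callback_count += 1

    def join(self) -> None:
        self.listeners.append(self._on_join)
        self.active_streams.add("video")
        for listener in self.listeners:
            listener()

    def leave(self) -> None:
        if not self.leak_listeners:
            self.listeners.clear()
        if not self.leak_streams:
            self.active_streams.clear()


def probe_rejoin(client: StubClient, cycles: int = 3) -> List[str]:
    # An empty result means no leak was observed.
    failures = []
    for cycle in range(1, cycles + 1):
        before = client.callback_count
        client.join()
        fired = client.callback_count - before
        if fired != 1:  # Assumption: one join callback per join.
            failures.append(f"cycle {cycle}: {fired} join callbacks")
        client.leave()
        if client.active_streams:
            failures.append(f"cycle {cycle}: streams left after leave")
    return failures
```

A listener leak only appears from the second cycle onward, so the probe needs at least two cycles.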

## 7) Fast Decision Tree

- Join fails immediately -> invalid/expired token or session field mismatch.
- Media state stuck -> listener missing or registered too late, or a permission/device problem.
- Inconsistent behavior after update -> wrapper/native SDK version mismatch.
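
For an immediate join failure, decoding the token payload separates an expired token from a session field mismatch. A minimal sketch, assuming the session name is carried in a `tpc` claim and expiry in `exp`; `diagnose_join_failure` is hypothetical and does not verify the signature.

```python
import base64
import json
import time
from typing import List, Optional


def diagnose_join_failure(token: str, session_name: str,
                          now: Optional[float] = None) -> List[str]:
    """Hypothetical debugging aid; never use it to authorize anything."""
    try:
        _, body, _ = token.split(".")
        # Restore the base64 padding that JWT segments omit.
        claims = json.loads(base64.urlsafe_b64decode(body + "=" * (-len(body) % 4)))
    except ValueError:  # Covers bad segment count, base64, and JSON.
        return ["malformed token"]
    if not isinstance(claims, dict):
        return ["malformed token"]

    now = time.time() if now is None else now
    findings = []
    exp = claims.get("exp")
    if not isinstance(exp, (int, float)) or exp <= now:
        findings.append("token expired or missing exp")
    if claims.get("tpc") != session_name:  # Assumed claim name.
        findings.append("session name mismatch")
    return findings
```

If this returns no findings, check the signature next, for example whether the backend signed with a secret that matches the SDK Key.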

## 8) Source Checkpoints

### Official docs

- https://developers.zoom.us/docs/video-sdk/unity/
- https://marketplacefront.zoom.us/sdk/custom/unity/index.html

### Raw docs in repo

- `tools/zoom-crawler/raw-docs/developers.zoom.us/docs/video-sdk/unity/`
- `tools/zoom-crawler/raw-docs/marketplacefront.zoom.us/sdk/video-sdk/unity/`
