---
name: zoom-video-sdk-unity
description: |
  Zoom Video SDK for Unity wrapper integrations. Use when building custom Unity-based
  video session experiences and mapping Unity scene/UI state to Video SDK events.
user-invocable: false
triggers:
  - "video sdk unity"
  - "zoom unity sdk"
  - "unity custom video"
  - "unity video session"
  - "unity video wrapper"
---

# Zoom Video SDK (Unity)

Use this skill when building Unity apps that integrate the Zoom Video SDK through its Unity wrapper APIs.

## Start Here

Read these files in order:

1. [unity.md](unity.md)
2. [concepts/lifecycle-workflow.md](concepts/lifecycle-workflow.md)
3. [concepts/architecture.md](concepts/architecture.md)
4. [examples/session-join-pattern.md](examples/session-join-pattern.md)
5. [scenarios/high-level-scenarios.md](scenarios/high-level-scenarios.md)
6. [references/unity-reference-map.md](references/unity-reference-map.md)
7. [references/environment-variables.md](references/environment-variables.md)
8. [references/versioning-and-compatibility.md](references/versioning-and-compatibility.md)
9. [troubleshooting/common-issues.md](troubleshooting/common-issues.md)

## Key Sources

- Docs: https://developers.zoom.us/docs/video-sdk/unity/
- API reference: https://marketplacefront.zoom.us/sdk/custom/unity/index.html
- Broader Video SDK guide: [../SKILL.md](../SKILL.md)

## Operations

- [RUNBOOK.md](RUNBOOK.md) - 5-minute preflight and debugging checklist.
