# Unity Architecture Concept

```mermaid
flowchart LR
  Scene[Unity Scene + UI] --> SessionMgr[Session Manager Script]
  SessionMgr --> Wrapper[Zoom Video SDK Unity Wrapper]
  SessionMgr --> TokenAPI[Token API]
  TokenAPI --> Signer[Server JWT Signer]
  Wrapper --> Events[SDK Event Callbacks]
  Events --> SessionMgr
  SessionMgr --> Scene
```

## Design guidance

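- Route all wrapper calls through a single Session Manager so scene and UI scripts never call the wrapper directly.
- Convert SDK event callbacks into explicit state updates in the Session Manager, and drive the scene from that state.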
- Keep credential logic out of the Unity client: request tokens from the Token API and leave signing to the server.
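
The three points above can be sketched as one small class. This is a language-neutral illustration in Python (a Unity project would write it in C#), not the wrapper's API: `SdkWrapper`, its methods, `fetch_token`, the event names, and the states are all hypothetical. It queues SDK callbacks and applies them once per frame.

```python
import queue
from enum import Enum, auto
from typing import Callable, Protocol


class SessionState(Enum):
    # Hypothetical states the scene can render from.
    IDLE = auto()
    JOINING = auto()
    IN_SESSION = auto()
    ERROR = auto()


class SdkWrapper(Protocol):
    """Hypothetical stand-in for the Unity wrapper; not its real interface."""

    def set_listener(self, listener: Callable[[str], None]) -> None: ...
    def join(self, session_name: str, token: str) -> None: ...
    def leave(self) -> None: ...


# Hypothetical event names mapped to the state each one produces.
_TRANSITIONS = {
    "joined": SessionState.IN_SESSION,
    "left": SessionState.IDLE,
    "error": SessionState.ERROR,
}


class SessionManager:
    """The only object that talks to the wrapper and the Token API."""

    def __init__(self, wrapper: SdkWrapper, fetch_token: Callable[[str], str]) -> None:
        self.state = SessionState.IDLE
        self._wrapper = wrapper
        # Hypothetical Token API client; no secret is held on this side.
        self._fetch_token = fetch_token
        self._events: "queue.Queue[str]" = queue.Queue()
        # Only enqueue here; update() applies the events.
        wrapper.set_listener(self._events.put)

    def join(self, session_name: str) -> None:
        token = self._fetch_token(session_name)
        self.state = SessionState.JOINING
        self._wrapper.join(session_name, token)

    def leave(self) -> None:
        # State changes later, when the "left" event is processed.
        self._wrapper.leave()

    def update(self) -> None:
        """Call once per frame on the main thread to apply pending events."""
        while True:
            try:
                event = self._events.get_nowait()
            except queue.Empty:
                return
            # Unknown events leave the state unchanged.
            self.state = _TRANSITIONS.get(event, self.state)
```

A C# port could use `ConcurrentQueue<T>` for the queue and drain it from `MonoBehaviour.Update()`, since most Unity APIs must be called from the main thread. The token request is synchronous here for brevity; in a scene it should be asynchronous so it does not block a frame.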
