# Unity Lifecycle Workflow

```mermaid
flowchart TD
  A[Get token from backend] --> B[Initialize Unity wrapper]
  B --> C[Bind SDK events]
  C --> D[Join session]
  D --> E[Map state to Unity scene/UI]
  E --> F[Handle media and participant updates]
  F --> G[Leave session]
  G --> H[Dispose wrapper/resources]
```
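
The diagram is a strictly linear chain, so one way to catch out-of-order calls (for example, joining before events are bound) is a small stage guard. This is a minimal sketch in Python for brevity; a Unity project would express the same idea in C#. `Stage`, `Lifecycle`, and the starting `IDLE` stage are hypothetical names, not part of the SDK wrapper.

```python
from enum import IntEnum


class Stage(IntEnum):
    """Hypothetical stage names: IDLE plus one per node in the diagram."""
    IDLE = 0           # assumption: state before any work has started
    TOKEN_READY = 1    # A: get token from backend
    INITIALIZED = 2    # B: initialize Unity wrapper
    EVENTS_BOUND = 3   # C: bind SDK events
    JOINED = 4         # D: join session
    SCENE_MAPPED = 5   # E: map state to Unity scene/UI
    ACTIVE = 6         # F: handle media and participant updates
    LEFT = 7           # G: leave session
    DISPOSED = 8       # H: dispose wrapper/resources


class Lifecycle:
    """Hypothetical guard that only allows the diagram's next step."""

    def __init__(self) -> None:
        self.stage = Stage.IDLE

    def advance(self, target: Stage) -> None:
        # Reject skipped, repeated, or backward transitions.
        if target != self.stage + 1:
            raise RuntimeError(
                f"cannot move from {self.stage.name} to {target.name}"
            )
        self.stage = target


lifecycle = Lifecycle()
lifecycle.advance(Stage.TOKEN_READY)
lifecycle.advance(Stage.INITIALIZED)
print(lifecycle.stage.name)  # prints "INITIALIZED"
```

The guard covers only the happy path drawn in the diagram; failure paths such as a rejected join would need extra transitions to teardown.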

## Operational sequence

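1. Request a session token from your backend.
2. Initialize the SDK wrapper, then bind its event handlers before joining so that join-time events are not missed.
3. Join the session with the topic/session name and a display identity.
4. Start and stop local media through the wrapper APIs.
5. Apply participant and media updates to Unity scene objects.
6. On leave or scene switch, leave the session first, then dispose the wrapper and its resources.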
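
The steps above can be sketched as a small controller. This is a minimal Python sketch against a stand-in wrapper: `FakeWrapper`, `SessionController`, their methods, the event tuples, and the sample values are all hypothetical and do not mirror the real wrapper API. In this sketch, events are queued and drained once per frame.

```python
from queue import Empty, SimpleQueue


class FakeWrapper:
    """Hypothetical stand-in for the SDK wrapper; records calls in order."""

    def __init__(self):
        self.calls = []
        self._handler = None

    def initialize(self):
        self.calls.append("initialize")

    def bind(self, handler):
        self._handler = handler
        self.calls.append("bind")

    def join(self, token, session_name, display_name):
        self.calls.append("join")
        self._handler(("joined", display_name))  # simulated join event

    def set_video(self, on):
        self.calls.append("video_on" if on else "video_off")

    def leave(self):
        self.calls.append("leave")

    def dispose(self):
        self._handler = None
        self.calls.append("dispose")


class SessionController:
    """Hypothetical controller that follows steps 1-6."""

    def __init__(self, wrapper, fetch_token):
        self.wrapper = wrapper
        self.fetch_token = fetch_token
        self.events = SimpleQueue()  # handoff to the frame loop
        self.scene = set()           # stands in for participant scene objects
        self._initialized = False
        self._joined = False

    def start(self, session_name, display_name):
        token = self.fetch_token()                            # step 1
        self.wrapper.initialize()                             # step 2
        self._initialized = True
        self.wrapper.bind(self.events.put)                    # bind before join
        self.wrapper.join(token, session_name, display_name)  # step 3
        self._joined = True

    def update(self):
        """Step 5: drain queued events and apply them to the scene."""
        while True:
            try:
                kind, name = self.events.get_nowait()
            except Empty:
                return
            if kind == "joined":
                self.scene.add(name)
            elif kind == "left":
                self.scene.discard(name)

    def close(self):
        """Step 6: leave, then dispose; repeated calls do nothing."""
        try:
            if self._joined:
                self._joined = False
                self.wrapper.leave()
        finally:
            # Dispose even if leave() raises.
            if self._initialized:
                self._initialized = False
                self.wrapper.dispose()
            self.scene.clear()


wrapper = FakeWrapper()
controller = SessionController(wrapper, lambda: "placeholder-token")
try:
    controller.start("demo-session", "Alice")
    wrapper.set_video(True)  # step 4
    controller.update()
finally:
    controller.close()
print(wrapper.calls)
# ['initialize', 'bind', 'join', 'video_on', 'leave', 'dispose']
```

In a Unity script, `update()` would roughly correspond to `Update()` and `close()` to both the leave action and `OnDestroy()`. Because both paths can fire for the same session, `close()` is written to be safe to call twice.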
