# Unity Session Join Pattern

```csharp
public async Task JoinVideoSession(string sessionName, string userName)
{
    var token = await tokenClient.FetchVideoToken(sessionName, userName);

    zoomSdk.Initialize(initParams);
    zoomSdk.OnSessionJoin += HandleSessionJoin;

    zoomSdk.JoinSession(sessionName, userName, token);

    zoomSdk.GetAudioHelper().StartAudio();
    zoomSdk.GetVideoHelper().StartVideo();
}
```

## Notes

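- Tie event handlers to the scene lifecycle: bind in `OnEnable` and unbind in `OnDisable`.
- Guard against stale handlers when reloading scenes: if the SDK instance outlives the scene, it keeps invoking any handler that a destroyed object never unbound.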
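
A minimal sketch of both notes, using a stand-in object that outlives the scene. `FakeSdk`, `RaiseSessionJoin`, and `SessionJoinBinding` are hypothetical names used for illustration and are not part of the Zoom SDK; the code is plain C# so it runs without Unity.

```csharp
using System;

// Hypothetical stand-in for a long-lived SDK object (not a Zoom SDK type).
public sealed class FakeSdk
{
    public event Action OnSessionJoin;

    // Hypothetical helper that simulates the SDK firing the event.
    public void RaiseSessionJoin() => OnSessionJoin?.Invoke();
}

// Hypothetical helper that owns a single subscription to OnSessionJoin.
public sealed class SessionJoinBinding
{
    private readonly FakeSdk sdk;
    private readonly Action onJoined;
    private bool bound;

    public SessionJoinBinding(FakeSdk sdk, Action onJoined)
    {
        this.sdk = sdk;
        this.onJoined = onJoined;
    }

    // Idempotent: repeated calls subscribe only once.
    public void Bind()
    {
        if (bound) return;
        sdk.OnSessionJoin += Handle;
        bound = true;
    }

    // Idempotent: safe to call when not bound.
    public void Unbind()
    {
        if (!bound) return;
        sdk.OnSessionJoin -= Handle;
        bound = false;
    }

    private void Handle()
    {
        // A dispatch already in progress uses the old invocation list,
        // so ignore calls that arrive after Unbind().
        if (!bound) return;
        onJoined();
    }
}
```

In a `MonoBehaviour`, call `Bind()` from `OnEnable` and `Unbind()` from `OnDisable`. Unity also calls `OnDisable` when an active object is destroyed, so a scene reload releases the old subscription.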
