# Unity Environment Variables

| Variable | Required | Used for | Where to find |
| --- | --- | --- | --- |
| `ZOOM_VIDEO_SDK_KEY` | Yes | Key half of the Video SDK credential pair (server use) | Zoom Marketplace -> Video SDK app -> App Credentials |
| `ZOOM_VIDEO_SDK_SECRET` | Yes (server only) | Token signing secret | Zoom Marketplace -> Video SDK app -> App Credentials |
| `VIDEO_SDK_TOKEN_ENDPOINT` | Yes | URL the Unity app calls to fetch a token | Your backend deployment config |
| `VIDEO_SDK_SESSION_NAME` | Runtime | Session/topic identifier | Generated by game/app workflow |
| `VIDEO_SDK_USER_NAME` | Runtime | Participant display name | Game/app profile identity |
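
The table implies a split between server-side credentials and the one required value the Unity app needs up front. A minimal sketch of a fail-fast check for that split, assuming the values are read from process environment variables; `load_required`, the two groupings, and the sample values are hypothetical and not part of the Zoom SDK.

```python
import os

# Assumed grouping, based on the table: credentials that stay on the backend.
SERVER_REQUIRED = ("ZOOM_VIDEO_SDK_KEY", "ZOOM_VIDEO_SDK_SECRET")
# Assumed grouping: the only required value the Unity app is configured with.
CLIENT_REQUIRED = ("VIDEO_SDK_TOKEN_ENDPOINT",)


def load_required(names, env=os.environ):
    """Hypothetical helper: return the named variables, or raise if any is unset or empty."""
    missing = [name for name in names if not env.get(name)]
    if missing:
        raise RuntimeError("Missing required variables: " + ", ".join(missing))
    return {name: env[name] for name in names}


# Placeholder values standing in for a real environment.
sample_env = {
    "ZOOM_VIDEO_SDK_KEY": "placeholder-key",
    "ZOOM_VIDEO_SDK_SECRET": "placeholder-secret",
    "VIDEO_SDK_TOKEN_ENDPOINT": "https://example.com/token",
}

server_config = load_required(SERVER_REQUIRED, sample_env)
client_config = load_required(CLIENT_REQUIRED, sample_env)
print(sorted(client_config))  # ['VIDEO_SDK_TOKEN_ENDPOINT']
```

Keeping the two lists separate makes it harder for the secret to leak into client configuration. The `Runtime` rows are left out of the check because they are only known once a session is being joined.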

## Runtime-only values

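- `VIDEO_SDK_TOKEN` should be short-lived and generated by your backend. The Unity app fetches it from `VIDEO_SDK_TOKEN_ENDPOINT` instead of signing it locally, so `ZOOM_VIDEO_SDK_SECRET` never leaves the server.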
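
A minimal sketch of how the backend could sign such a token, assuming it is an HS256 JWT. The claim names (`app_key`, `tpc`, `role_type`, `version`), their values, and the 30-minute lifetime are assumptions to check against the current Video SDK authorization docs; `make_video_sdk_token` and `b64url` are hypothetical helpers.

```python
import base64
import hashlib
import hmac
import json
import time


def b64url(data):
    """Base64url-encode bytes without padding, as JWT segments require."""
    return base64.urlsafe_b64encode(data).rstrip(b"=").decode("ascii")


def make_video_sdk_token(sdk_key, sdk_secret, session_name, ttl_seconds=1800, now=None):
    """Hypothetical helper: sign a short-lived token. Run on the backend only."""
    issued_at = int(time.time()) if now is None else now
    header = {"alg": "HS256", "typ": "JWT"}  # assumption: HS256-signed JWT
    # Assumption: claim names and values below; verify against the Zoom docs.
    payload = {
        "app_key": sdk_key,              # ZOOM_VIDEO_SDK_KEY
        "tpc": session_name,             # VIDEO_SDK_SESSION_NAME
        "role_type": 0,                  # assumed to mean a regular participant
        "version": 1,
        "iat": issued_at,
        "exp": issued_at + ttl_seconds,  # keeps the token short-lived
    }
    # Signing input is "<encoded header>.<encoded payload>".
    signing_input = ".".join(
        b64url(json.dumps(part, separators=(",", ":")).encode("utf-8"))
        for part in (header, payload)
    )
    # ZOOM_VIDEO_SDK_SECRET is used only as the HMAC key; it is not embedded in the token.
    signature = hmac.new(
        sdk_secret.encode("utf-8"), signing_input.encode("ascii"), hashlib.sha256
    ).digest()
    return f"{signing_input}.{b64url(signature)}"


# Placeholder credentials and a fixed timestamp for illustration.
token = make_video_sdk_token("placeholder-key", "placeholder-secret", "demo-session", now=1_700_000_000)
print(token.count("."))  # 2
```

The handler behind `VIDEO_SDK_TOKEN_ENDPOINT` would return only this string to the Unity app. A maintained JWT library is usually preferable to hand-rolled signing in production; the standard library is used here to keep the steps visible.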
