# Unity Reference Map

## Docs anchors

- Integration docs: https://developers.zoom.us/docs/video-sdk/unity/
- API reference index: https://marketplacefront.zoom.us/sdk/custom/unity/index.html

## API areas to focus on

- Core SDK wrapper classes
- Session context and initialization parameters
- Audio and video helper wrappers
- Delegate and event interfaces for participant and media state

## Crawl summary

- Reference pages crawled: 98
- Docs pages crawled: 6 (5 Markdown files persisted)
