# Unity Versioning and Compatibility

## Package evidence

- Wrapper package: `unity-zoom-video-sdk-0.0.2-beta.zip`
- The archive contains the `ZoomVideoSDK.unitypackage` wrapper bundle.
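
To confirm that a downloaded archive matches this evidence, you can check its contents before importing anything into Unity. The following is a minimal sketch, not part of the SDK: the helper `find_wrapper_bundle` is hypothetical, and it makes no assumption about which folder inside the archive holds the bundle.

```python
import zipfile
from pathlib import PurePosixPath

# File name of the wrapper bundle expected inside the archive.
EXPECTED_BUNDLE = "ZoomVideoSDK.unitypackage"


def find_wrapper_bundle(archive):
    """Hypothetical helper: list archive entries named like the wrapper bundle.

    `archive` may be a file path or a binary file-like object.
    """
    with zipfile.ZipFile(archive) as zf:
        # Compare only the final path component, so any folder depth matches.
        return [
            entry
            for entry in zf.namelist()
            if PurePosixPath(entry).name == EXPECTED_BUNDLE
        ]
```

Call it as `find_wrapper_bundle("unity-zoom-video-sdk-0.0.2-beta.zip")`. An empty list means the archive does not contain the expected bundle.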

## Compatibility notes

- The Unity wrapper is versioned independently of the native Android, iOS, and macOS SDK release streams.
- Validate each API or event you plan to use against the wrapper reference docs before implementing it.
- Assume the wrapper may expose only a subset of the features available in the native SDKs.

## Contradictions or drift to watch

- The wrapper release (`0.0.2-beta`) is substantially behind the native `2.5.0` package family.
- Documentation and feature names may differ between the wrapper and native platform references.
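
When porting from a native reference, naming drift can be triaged by pairing each native name with its closest wrapper name. The sketch below uses case-insensitive fuzzy matching from the standard `difflib` module. The helper `match_names`, the `0.8` cutoff, and all sample names are illustrative assumptions, not real SDK identifiers.

```python
from difflib import get_close_matches


def match_names(native_names, wrapper_names, cutoff=0.8):
    """Hypothetical helper: map each native name to a wrapper candidate or None."""
    # Lowercase keys so camelCase and PascalCase spellings compare equal.
    by_lower = {name.lower(): name for name in wrapper_names}
    report = {}
    for name in native_names:
        close = get_close_matches(name.lower(), list(by_lower), n=1, cutoff=cutoff)
        report[name] = by_lower[close[0]] if close else None
    return report


# Placeholder names for illustration only; these are not SDK APIs.
native = ["startFoo", "onBarChanged", "enableBaz"]
wrapper = ["StartFoo", "OnBarChange"]
report = match_names(native, wrapper)
```

Treat each match as a candidate to confirm in the docs, since similar names do not guarantee identical behavior. A `None` result points to either a larger rename or a feature the wrapper may not expose.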
