# Unity High-Level Scenarios

## 1. Interactive virtual events

- Unity scene-based sessions with branded interaction elements.
- Runtime participant controls and custom overlays.
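
One way to keep controls and overlays consistent is to derive both from participant state. This is a minimal engine-agnostic sketch in Python (a Unity project would port it to C#). `Participant`, `overlay_for`, and the badge and control names are hypothetical, not SDK APIs.

```python
from dataclasses import dataclass


@dataclass
class Participant:
    """Hypothetical local mirror of one participant's session state."""
    user_id: str
    name: str
    muted: bool = False
    video_on: bool = True


def overlay_for(target: Participant, viewer_id: str) -> dict:
    """Describe the overlay that viewer_id sees on target's tile."""
    badges = []
    if target.muted:
        badges.append("muted")
    if not target.video_on:
        badges.append("camera_off")

    controls = []
    if target.user_id == viewer_id:
        # Show toggles for the viewer's own audio and video.
        controls.append("unmute" if target.muted else "mute")
        controls.append("stop_video" if target.video_on else "start_video")

    return {"label": target.name, "badges": badges, "controls": controls}
```

Because the function has no side effects, the scene can rebuild an overlay whenever participant state changes instead of patching UI elements one by one.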

## 2. Training simulators with a live instructor

- Instructor-led sessions embedded in simulation environments.
- Token-authenticated joins mapped to training cohorts.

## 3. Support walkthrough spaces

- Agent and customer co-presence in guided Unity environments.
- Scene state tied to session participant roles.
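
Tying scene state to roles can be as simple as checking each requested action against a permission table before applying it. This is a minimal engine-agnostic sketch in Python (C# in a Unity project). `Role`, `ALLOWED_ACTIONS`, `WalkthroughScene`, and the action names are hypothetical, and the split of permissions between agent and customer is an assumption.

```python
from dataclasses import dataclass, field
from enum import Enum
from typing import Dict, Optional


class Role(Enum):
    AGENT = "agent"
    CUSTOMER = "customer"


# Assumed policy: only the agent moves the walkthrough forward.
ALLOWED_ACTIONS = {
    Role.AGENT: {"advance_step", "highlight"},
    Role.CUSTOMER: {"highlight"},
}


@dataclass
class WalkthroughScene:
    """Hypothetical shared scene state for one support session."""
    roles: Dict[str, Role] = field(default_factory=dict)
    step: int = 0
    highlighted: Optional[str] = None

    def apply(self, user_id: str, action: str, target: Optional[str] = None) -> bool:
        """Apply the action if the user's role permits it; return whether it ran."""
        role = self.roles.get(user_id)
        if role is None or action not in ALLOWED_ACTIONS[role]:
            return False
        if action == "advance_step":
            self.step += 1
            self.highlighted = None  # highlights belong to the previous step
        else:
            self.highlighted = target
        return True
```

Unknown users are rejected by default, so a participant whose role has not been assigned yet cannot change the scene.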

## 4. Product demo theaters

- Host-controlled interactive demo rooms.
- Stage, spotlight, and audience states driven by event callbacks.
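
The callback-driven states can be sketched as a queue that callbacks write to and the frame loop drains. This is a minimal engine-agnostic sketch in Python (C# in a Unity project). `DemoTheater` and the event names (`joined`, `promoted`, `spotlighted`, `left`) are hypothetical, not SDK callback names.

```python
import queue
from typing import Optional, Set


class DemoTheater:
    """Hypothetical stage, spotlight, and audience model for one demo room."""

    def __init__(self) -> None:
        self.audience: Set[str] = set()
        self.stage: Set[str] = set()
        self.spotlight: Optional[str] = None
        self._events = queue.SimpleQueue()  # safe to write from other threads

    def on_event(self, kind: str, user_id: str) -> None:
        # Called from callbacks: only enqueue, never touch scene state here.
        self._events.put((kind, user_id))

    def update(self) -> None:
        # Called once per frame: apply pending events in arrival order.
        while True:
            try:
                kind, user_id = self._events.get_nowait()
            except queue.Empty:
                return
            self._apply(kind, user_id)

    def _apply(self, kind: str, user_id: str) -> None:
        if kind == "joined":
            self.audience.add(user_id)
        elif kind == "promoted" and user_id in self.audience:
            self.audience.remove(user_id)
            self.stage.add(user_id)
        elif kind == "spotlighted" and user_id in self.stage:
            # In this sketch, only on-stage participants can hold the spotlight.
            self.spotlight = user_id
        elif kind == "left":
            self.audience.discard(user_id)
            self.stage.discard(user_id)
            if self.spotlight == user_id:
                self.spotlight = None
```

Most of the Unity API must be called from the main thread, so draining the queue in a per-frame hook such as `Update` keeps scene changes on that thread.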

## 5. Experimental mixed-reality collaboration

- Session media integrated with custom rendering pipelines.
- Explicit fallback paths when the Unity wrapper lacks feature parity.
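
An explicit fallback can be expressed as an ordered list of rendering paths, each with the capabilities it needs. This is a minimal engine-agnostic sketch in Python (C# in a Unity project), assuming the app can determine its capabilities at startup. `RENDER_PATHS`, `choose_render_path`, and all path and capability names are hypothetical, not wrapper APIs.

```python
import logging
from typing import Iterable

logger = logging.getLogger(__name__)

# Hypothetical paths, most preferred first, with the capabilities each requires.
RENDER_PATHS = [
    ("custom_pipeline", {"raw_video_frames", "audio"}),
    ("flat_panel", {"default_video_view", "audio"}),
    ("audio_only", {"audio"}),
]


def choose_render_path(capabilities: Iterable[str]) -> str:
    """Return the first path whose requirements are all available."""
    available = set(capabilities)
    for name, required in RENDER_PATHS:
        missing = required - available
        if not missing:
            return name
        # Log each downgrade so parity gaps stay visible.
        logger.warning("Skipping %s, missing: %s", name, sorted(missing))
    raise RuntimeError("No supported rendering path on this platform")
```

Raising an error when nothing matches lets the app show a clear unsupported-platform message instead of joining with a blank view.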
