# Unity Common Issues

## Missing API from native docs

- Confirm the API appears in the Unity wrapper reference, not only in the native SDK docs.
- Add fallback logic for features the wrapper does not support.
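
One way to structure the fallback is a feature gate: register only the features you have confirmed in the wrapper reference, and route everything else to a fallback. This is a minimal, engine-agnostic sketch in Python; `FeatureGate` and the feature names are hypothetical and are not part of the Zoom SDK.

```python
from typing import Callable, Dict


class FeatureGate:
    """Hypothetical helper, not an SDK type."""

    def __init__(self) -> None:
        self._handlers: Dict[str, Callable[[], str]] = {}

    def register(self, feature: str, handler: Callable[[], str]) -> None:
        # Register a feature only after confirming it in the wrapper reference.
        self._handlers[feature] = handler

    def is_supported(self, feature: str) -> bool:
        return feature in self._handlers

    def run(self, feature: str, fallback: Callable[[], str]) -> str:
        # Unregistered features take the fallback path instead of failing.
        return self._handlers.get(feature, fallback)()


gate = FeatureGate()
gate.register("feature_a", lambda: "wrapper call")  # placeholder feature name
print(gate.run("feature_a", lambda: "control hidden"))  # wrapper call
print(gate.run("feature_b", lambda: "control hidden"))  # control hidden
```

In C#, a direct call to a method the wrapper lacks fails at compile time, so an explicit table like this keeps unsupported features out of the build and gives the UI one place to ask what is available.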

## Join/session event issues

- Verify that the token is valid and that wrapper event handlers are bound before you join, so early events are not missed.
- Ensure scene loads and unloads do not destroy the objects that own active handlers.
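
The token and binding-order checks can be sketched as a join helper that rejects an expired token, binds handlers, and only then joins. This assumes the token is a JWT with an `exp` claim; `FakeClient`, `join_session`, and the `session_join` event name are hypothetical stand-ins, not wrapper APIs.

```python
import base64
import json
import time
from typing import Callable, Dict, List


def seconds_until_expiry(token: str) -> float:
    """Read the exp claim. Assumes a JWT; does NOT verify the signature."""
    payload = token.split(".")[1]
    payload += "=" * (-len(payload) % 4)  # restore stripped base64 padding
    claims = json.loads(base64.urlsafe_b64decode(payload))
    return claims["exp"] - time.time()


class FakeClient:
    """Hypothetical stand-in for the wrapper client."""

    def __init__(self) -> None:
        self._handlers: Dict[str, List[Callable[[], None]]] = {}

    def on(self, event: str, handler: Callable[[], None]) -> None:
        self._handlers.setdefault(event, []).append(handler)

    def join(self, token: str) -> None:
        # Worst case: the event fires at once, so late handlers miss it.
        for handler in self._handlers.get("session_join", []):
            handler()


def join_session(
    client: FakeClient, token: str, handlers: Dict[str, Callable[[], None]]
) -> None:
    if seconds_until_expiry(token) <= 0:
        raise ValueError("token expired; request a new one")
    for event, handler in handlers.items():
        client.on(event, handler)  # bind first
    client.join(token)  # then join
```

An expiry check only rules out one cause: a token can still be rejected for a bad signature or wrong claims. For the scene lifecycle case, one option in Unity is to keep the handler-owning object alive with `Object.DontDestroyOnLoad`.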

## Platform build permission problems

- Confirm microphone and camera permissions are declared in the build settings for each target platform.
- Re-test on a clean device or fresh install so the permission prompts appear again.
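
A small script can confirm that the declarations reached the build output. This sketch assumes Android and iOS targets, a plain-text `AndroidManifest.xml` (the copy inside an APK is binary), and the generated `Info.plist`. The function names are hypothetical, and the SDK may need more entries than the microphone and camera ones checked here.

```python
import plistlib
import xml.etree.ElementTree as ET
from typing import List

ANDROID_NAME = "{http://schemas.android.com/apk/res/android}name"

# Assumption: only microphone and camera entries are checked.
ANDROID_REQUIRED = ["android.permission.RECORD_AUDIO", "android.permission.CAMERA"]
IOS_REQUIRED = ["NSMicrophoneUsageDescription", "NSCameraUsageDescription"]


def missing_android_permissions(manifest_xml: str) -> List[str]:
    """Hypothetical helper: list required permissions absent from the manifest."""
    root = ET.fromstring(manifest_xml)
    declared = {node.get(ANDROID_NAME) for node in root.findall("uses-permission")}
    return [name for name in ANDROID_REQUIRED if name not in declared]


def missing_ios_descriptions(info_plist: bytes) -> List[str]:
    """Hypothetical helper: list usage description keys that are absent or empty."""
    plist = plistlib.loads(info_plist)
    return [key for key in IOS_REQUIRED if not plist.get(key)]
```

An empty result means the entries are declared, not granted. The user still has to accept the runtime prompt, which is why the clean-device re-test matters.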

## Rendering/state mismatch

- Drive scene state from SDK events so the scene stays in sync with the session.
- Reset participant objects on leave and rejoin so stale ones are not reused.
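
Both points can be sketched as a registry that changes only in response to events and tears down its views on leave. This is an engine-agnostic model; `ParticipantRegistry`, `View`, and the `on_*` method names are hypothetical, so map them to the callbacks your wrapper version exposes.

```python
from dataclasses import dataclass
from typing import Dict


@dataclass
class View:
    """Hypothetical stand-in for a participant's scene object."""

    user_id: str
    destroyed: bool = False

    def destroy(self) -> None:
        self.destroyed = True


class ParticipantRegistry:
    """Hypothetical helper: mutated only from SDK event callbacks."""

    def __init__(self) -> None:
        self.views: Dict[str, View] = {}

    def on_user_join(self, user_id: str) -> None:
        self.on_user_leave(user_id)  # drop any stale view for this user first
        self.views[user_id] = View(user_id)

    def on_user_leave(self, user_id: str) -> None:
        view = self.views.pop(user_id, None)
        if view is not None:  # tolerate duplicate or unknown leave events
            view.destroy()

    def on_session_leave(self) -> None:
        # Clear everything so a rejoin starts from an empty scene.
        for view in self.views.values():
            view.destroy()
        self.views.clear()
```

Creating a fresh view on every join costs a little more than reusing one, but it avoids carrying render state over from the previous session.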
