# Unity Video SDK Overview

## What this platform skill is for

- Integrating the Zoom Video SDK wrapper into Unity projects
- Building custom in-scene video experiences
- Mapping session lifecycle and participant events onto the Unity game loop and UI
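
One common way to map SDK events onto a game loop is to queue them in the callback and apply them once per frame, since most Unity APIs may only be called from the main thread. This is a minimal sketch of that pattern. It is written in Python for brevity; Unity code would be C#. The class, method, and event names are hypothetical and are not part of the wrapper's API.

```python
import queue


class EventPump:
    """Hypothetical helper: buffers SDK events until the next frame."""

    def __init__(self):
        self._events = queue.SimpleQueue()  # thread-safe FIFO
        self.participants = set()           # stand-in for scene/UI state

    def on_sdk_event(self, kind, user):
        # Only enqueues; state changes happen in update().
        self._events.put((kind, user))

    def update(self):
        # Analogous to MonoBehaviour.Update(): drain the queue on the main thread.
        while True:
            try:
                kind, user = self._events.get_nowait()
            except queue.Empty:
                return
            if kind == "join":      # hypothetical event name
                self.participants.add(user)
            elif kind == "leave":   # hypothetical event name
                self.participants.discard(user)


pump = EventPump()


def simulate_sdk_events():
    pump.on_sdk_event("join", "alice")
    pump.on_sdk_event("join", "bob")
    pump.on_sdk_event("leave", "bob")


simulate_sdk_events()

pump.update()
print(sorted(pump.participants))  # ['alice']
```

Because events are applied in arrival order, a quick join followed by a leave resolves correctly within a single frame.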

## Primary implementation path

1. The backend generates a short-lived Video SDK token.
2. Unity initializes the wrapper objects and binds event handlers.
3. Unity joins the session with the token, session name, and user identity.
4. Unity updates the scene and UI in response to SDK callbacks.
5. Unity leaves the session and disposes of the wrapper resources.
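
The steps above can be sketched as a scoped session, which shows the ordering and makes cleanup run even when an earlier step fails. This is a minimal Python model of the flow, not the wrapper's API: `FakeWrapper`, its `initialize`/`join`/`leave`/`dispose` methods, `fetch_token`, and the event name are all hypothetical stand-ins.

```python
from contextlib import contextmanager


class FakeWrapper:
    """Hypothetical stand-in for the Unity wrapper; records call order."""

    def __init__(self):
        self.calls = []
        self._on_event = None

    def initialize(self, on_event):
        self._on_event = on_event
        self.calls.append("initialize")

    def join(self, token, session_name, user_name):
        self.calls.append("join")
        self._on_event("session_joined")  # hypothetical event name

    def leave(self):
        self.calls.append("leave")

    def dispose(self):
        self.calls.append("dispose")


@contextmanager
def video_session(wrapper, fetch_token, session_name, user_name, on_event):
    token = fetch_token(session_name, user_name)      # step 1: ask the backend
    wrapper.initialize(on_event)                      # step 2: bind before joining
    try:
        wrapper.join(token, session_name, user_name)  # step 3
        try:
            yield wrapper                             # step 4: scene runs here
        finally:
            wrapper.leave()                           # step 5: only after a successful join
    finally:
        wrapper.dispose()                             # step 5: always after initialize


events = []
wrapper = FakeWrapper()
with video_session(wrapper, lambda s, u: "fake-token", "demo", "alice", events.append):
    pass

print(wrapper.calls)  # ['initialize', 'join', 'leave', 'dispose']
```

Binding handlers before joining avoids missing the first callbacks. In Unity, the cleanup half would typically be triggered from lifecycle hooks such as `OnDestroy` or `OnApplicationQuit`.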

## Prerequisites

- A Unity project with `ZoomVideoSDK.unitypackage` imported
- A backend endpoint that issues Video SDK tokens
- Microphone and camera permissions configured for each target build platform
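
The token endpoint keeps the SDK secret out of the Unity build. Below is a minimal sketch of its signing step, which produces an HS256-signed JWT. The claim names (`app_key`, `tpc`, `role_type`, `version`), the role values, and the two-hour lifetime follow the other Video SDK token examples in this plugin; `issue_token` is a hypothetical helper.

```python
import base64
import hashlib
import hmac
import json
import time


def b64url(data: bytes) -> str:
    """Base64url-encode without padding, as JWT requires."""
    return base64.urlsafe_b64encode(data).rstrip(b"=").decode("ascii")


def issue_token(sdk_key, sdk_secret, session_name, role_type=0, ttl_seconds=7200, now=None):
    """Hypothetical helper: build and sign a short-lived session token."""
    issued_at = (int(time.time()) if now is None else now) - 30
    header = {"alg": "HS256", "typ": "JWT"}
    payload = {
        "app_key": sdk_key,
        "tpc": session_name,     # must match the name Unity joins with
        "role_type": role_type,  # 0 = participant, 1 = host
        "version": 1,
        "iat": issued_at,
        "exp": issued_at + ttl_seconds,
    }
    signing_input = ".".join(
        b64url(json.dumps(part, separators=(",", ":")).encode("utf-8"))
        for part in (header, payload)
    )
    signature = hmac.new(
        sdk_secret.encode("utf-8"), signing_input.encode("ascii"), hashlib.sha256
    ).digest()
    return f"{signing_input}.{b64url(signature)}"


# Placeholder credentials; load real ones from server-side configuration.
token = issue_token("example-key", "example-secret", "demo")
print(token.count("."))  # 2
```

A real endpoint should also authenticate the caller and decide the role on the server rather than trusting the client.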

## Important notes

- The Unity wrapper version may lag behind the native SDK versions.
- Confirm that a feature is available in the Unity wrapper before promising parity with native platforms.
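
One way to act on these notes is to gate features on a table of combinations you have verified yourself, and to treat anything unlisted as unavailable. This is a minimal sketch. The wrapper package version carries a suffix (`0.0.2-beta`), so the parser drops it before comparing; the feature names, platforms, and version numbers in the code are hypothetical placeholders, not real support data.

```python
# Hypothetical placeholders: (feature, platform) -> lowest wrapper version verified.
VERIFIED = {
    ("feature_a", "platform_x"): "1.2.0",
    ("feature_a", "platform_y"): "1.10.0",
}


def parse_version(text):
    # Drop a suffix such as "-beta" first. Tuples compare numerically,
    # so "1.10.0" sorts after "1.9.0" (a string comparison would not).
    return tuple(int(part) for part in text.split("-")[0].split("."))


def is_available(feature, platform, wrapper_version):
    minimum = VERIFIED.get((feature, platform))
    if minimum is None:
        return False  # unverified combinations stay disabled
    return parse_version(wrapper_version) >= parse_version(minimum)


print(is_available("feature_a", "platform_x", "1.9.0"))  # True
print(is_available("feature_a", "platform_y", "1.9.0"))  # False
```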

## Source links

- Docs: https://developers.zoom.us/docs/video-sdk/unity/
- API reference: https://marketplacefront.zoom.us/sdk/custom/unity/index.html
