# Video SDK Web 5-Minute Preflight Runbook

Run these checks before starting deep debugging.

## Skill Doc Standard Note

- Skill entrypoint is `SKILL.md`.
- This runbook is an operational convention (recommended), not a required skill file.
- SDK/API names can drift between versions; validate current names against the official docs or `raw-docs/` before release.

## 1) Confirm Integration Surface

- Confirm this is a custom Video SDK session flow for Web (not Meeting SDK).
- Verify that UI and state are driven by session events, not meeting semantics.
- On wrapper platforms, also check that state stays synchronized across the JS/native bridge.
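
A quick way to confirm the surface is to look at which SDK package the app depends on. A minimal sketch, assuming the npm package names `@zoom/videosdk` and `@zoom/meetingsdk` (verify for your version); `detectSurface` is a hypothetical helper.

```typescript
// Assumption: npm package names; verify them for your SDK version.
const VIDEO_SDK_PKG = "@zoom/videosdk";
const MEETING_SDK_PKG = "@zoom/meetingsdk";

type Surface = "video-sdk" | "meeting-sdk" | "both" | "unknown";

// Hypothetical helper: classify the `dependencies` map from package.json.
function detectSurface(dependencies: Record<string, string>): Surface {
  const hasVideo = VIDEO_SDK_PKG in dependencies;
  const hasMeeting = MEETING_SDK_PKG in dependencies;
  if (hasVideo && hasMeeting) return "both";
  if (hasVideo) return "video-sdk";
  if (hasMeeting) return "meeting-sdk";
  return "unknown";
}
```

An SDK loaded from a script tag does not appear in `package.json`, so treat `unknown` as "check manually".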

## 2) Confirm Required Credentials

- Video SDK app credentials (SDK Key/Secret) are stored server-side.
- The session JWT is generated by the backend.
- Session fields (`sessionName`, `userName`, role type) are resolved before join.
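
The backend can enforce this checklist by refusing to build a token payload until every field is present. A minimal sketch, assuming the claim names `app_key`, `tpc`, `role_type`, `version`, `iat`, and `exp`, role values 0/1, and a two-hour lifetime (confirm all of these in the current docs); `SessionFields` and `buildSessionClaims` are hypothetical, and signing is left to your JWT library.

```typescript
// Hypothetical shape of the fields resolved before join.
interface SessionFields {
  sessionName: string;
  userName: string;
  roleType: 0 | 1; // Assumption: 1 = host, 0 = participant.
}

// Hypothetical backend helper: validates inputs and returns the unsigned JWT payload.
function buildSessionClaims(
  sdkKey: string,
  fields: SessionFields,
  nowSec: number,
  ttlSec = 2 * 60 * 60, // Assumption: two-hour lifetime.
) {
  const required = { sdkKey, sessionName: fields.sessionName, userName: fields.userName };
  const missing = Object.entries(required)
    .filter(([, value]) => value.trim() === "")
    .map(([name]) => name);
  if (missing.length > 0) throw new Error(`Missing: ${missing.join(", ")}`);

  // Assumption: claim names below; validate them against current docs.
  return {
    app_key: sdkKey,
    tpc: fields.sessionName,
    role_type: fields.roleType,
    version: 1,
    iat: nowSec,
    exp: nowSec + ttlSec,
  };
}
```

The SDK Secret is used only to sign this payload on the server; the browser receives the signed token, never the secret.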

## 3) Confirm Lifecycle Order

1. Initialize SDK client/context and register event listeners.
2. Generate/fetch session token from backend.
3. Join session and establish media streams.
4. Handle participant/media/control events during active session.
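
The steps above can be sketched as one ordered function. `SessionClient`, its methods, and `startSession` are hypothetical stand-ins for your wrapper around the SDK client, not the SDK's own API.

```typescript
type Handler = (payload: unknown) => void;

// Hypothetical wrapper interface; map each method to the real SDK call.
interface SessionClient {
  init(): Promise<void>;
  on(event: string, handler: Handler): void;
  join(sessionName: string, token: string, userName: string): Promise<void>;
  startMedia(): Promise<void>;
}

// Hypothetical helper that enforces the lifecycle order.
async function startSession(
  client: SessionClient,
  fetchToken: (sessionName: string) => Promise<string>,
  sessionName: string,
  userName: string,
  handlers: Record<string, Handler>,
): Promise<void> {
  // 1. Initialize, then bind listeners before joining.
  await client.init();
  for (const [event, handler] of Object.entries(handlers)) client.on(event, handler);

  // 2. Fetch the session token from the backend.
  const token = await fetchToken(sessionName);

  // 3. Join first, then start media. Step 4 runs inside the bound handlers.
  await client.join(sessionName, token, userName);
  await client.startMedia();
}
```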

## 4) Confirm Event/State Handling

- Keep participant state keyed by user/session IDs.
- Reconcile subscribe/unsubscribe transitions for video/audio/share streams.
- Treat reconnect and device-change events as first-class state transitions.
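
One way to apply these rules is a single reducer that owns participant and media state. A minimal sketch: the event names, `SessionState`, and `reduceSession` are hypothetical.

```typescript
type Media = "video" | "audio" | "share";

// Hypothetical app-level events; translate SDK callbacks into these.
type SessionEvent =
  | { kind: "joined" | "left"; userId: number }
  | { kind: "subscribed" | "unsubscribed"; userId: number; media: Media }
  | { kind: "reconnected"; userIds: number[] }
  | { kind: "deviceChanged"; deviceId: string };

interface SessionState {
  participants: Map<number, Set<Media>>; // userId -> subscribed streams
  activeDeviceId: string | null;
}

// Hypothetical reducer: returns a new state and never mutates the input.
function reduceSession(state: SessionState, event: SessionEvent): SessionState {
  const participants = new Map(state.participants);
  switch (event.kind) {
    case "joined":
      // A duplicate join keeps existing subscriptions.
      if (!participants.has(event.userId)) participants.set(event.userId, new Set<Media>());
      return { ...state, participants };
    case "left":
      participants.delete(event.userId);
      return { ...state, participants };
    case "subscribed":
    case "unsubscribed": {
      const current = participants.get(event.userId);
      if (!current) return state; // Ignore late events for users who already left.
      const next = new Set(current);
      if (event.kind === "subscribed") next.add(event.media);
      else next.delete(event.media);
      participants.set(event.userId, next);
      return { ...state, participants };
    }
    case "reconnected": {
      // Rebuild the roster from the current user IDs.
      const roster = new Map<number, Set<Media>>();
      for (const id of event.userIds) roster.set(id, participants.get(id) ?? new Set<Media>());
      return { ...state, participants: roster };
    }
    case "deviceChanged":
      return { ...state, activeDeviceId: event.deviceId };
  }
}
```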

## 5) Confirm Cleanup + Upgrade Posture

- Leave/end session and release helper/client resources.
- Remove listeners to avoid duplicate callbacks on rejoin.
- Re-check SDK version compatibility before deploying updates.
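
Listener cleanup is easier when every binding is recorded at registration time. A minimal sketch, assuming a client that exposes `on`, `off`, and `leave`; `LeavableClient`, `createListenerScope`, and `teardown` are hypothetical.

```typescript
type Listener = (payload: unknown) => void;

// Hypothetical subset of the client; confirm method names for your version.
interface LeavableClient {
  on(event: string, listener: Listener): void;
  off(event: string, listener: Listener): void;
  leave(): Promise<void>;
}

// Hypothetical helper: remembers each binding so it can be removed later.
function createListenerScope(client: LeavableClient) {
  const bound: Array<[string, Listener]> = [];
  return {
    on(event: string, listener: Listener): void {
      client.on(event, listener);
      bound.push([event, listener]);
    },
    dispose(): void {
      // splice(0) empties the list, so a second dispose() is a no-op.
      for (const [event, listener] of bound.splice(0)) client.off(event, listener);
    },
  };
}

// Hypothetical helper: listeners are removed even if leave() rejects.
async function teardown(client: LeavableClient, scope: { dispose(): void }): Promise<void> {
  try {
    await client.leave();
  } finally {
    scope.dispose();
  }
}
```

Storing the original function reference matters because removal typically matches listeners by identity.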

## 6) Quick Probes

- Token issuance and the join flow succeed end-to-end at least once.
- Audio/video publish and subscribe operations complete with the expected callbacks.
- Leave/rejoin works without leaking listeners or stream state.
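
The leave/rejoin probe can be automated by comparing counts against a baseline after each cycle. A minimal sketch, assuming your app tracks its own listener and stream counts; `ProbeTarget` and `probeRejoin` are hypothetical, not SDK APIs.

```typescript
// Hypothetical app-level hooks; the counters come from your own bookkeeping.
interface ProbeTarget {
  join(): Promise<void>;
  leave(): Promise<void>;
  listenerCount(): number;
  activeStreamCount(): number;
}

// Hypothetical probe: returns one message per leak, or an empty array if clean.
async function probeRejoin(target: ProbeTarget, cycles = 2): Promise<string[]> {
  const baseListeners = target.listenerCount();
  const baseStreams = target.activeStreamCount();
  const failures: string[] = [];
  for (let cycle = 1; cycle <= cycles; cycle++) {
    await target.join();
    await target.leave();
    const listeners = target.listenerCount() - baseListeners;
    const streams = target.activeStreamCount() - baseStreams;
    if (listeners > 0) failures.push(`cycle ${cycle}: ${listeners} leaked listener(s)`);
    if (streams > 0) failures.push(`cycle ${cycle}: ${streams} leaked stream(s)`);
  }
  return failures;
}
```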

## 7) Fast Decision Tree

- Join fails immediately -> suspect an invalid/expired token or a session field mismatch.
- Media state is stuck -> suspect listener binding/order, or a permission/device problem.
- Behavior is inconsistent after an update -> suspect a wrapper/native SDK version mismatch.
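
For the "join fails immediately" branch, decoding the token payload narrows the cause quickly. A minimal sketch, assuming the session name is carried in a `tpc` claim and compared exactly; `diagnoseToken` is a hypothetical helper that does not verify the signature.

```typescript
type TokenDiagnosis = "malformed" | "expired" | "session-mismatch" | "no-local-issue";

// Hypothetical helper: inspects the JWT payload only; the signature is not checked.
function diagnoseToken(token: string, sessionName: string, nowSec: number): TokenDiagnosis {
  const parts = token.split(".");
  if (parts.length !== 3) return "malformed";
  try {
    // Convert base64url to padded base64, then decode the bytes as UTF-8 JSON.
    const base64 = parts[1].replace(/-/g, "+").replace(/_/g, "/");
    const padded = base64.padEnd(Math.ceil(base64.length / 4) * 4, "=");
    const bytes = Uint8Array.from(atob(padded), (ch) => ch.charCodeAt(0));
    const claims = JSON.parse(new TextDecoder().decode(bytes));

    if (typeof claims.exp !== "number") return "malformed";
    if (claims.exp <= nowSec) return "expired"; // exp is in seconds since the epoch.
    if (claims.tpc !== sessionName) return "session-mismatch"; // Assumption: `tpc` claim.
    return "no-local-issue";
  } catch {
    return "malformed";
  }
}
```

`no-local-issue` does not prove the token is valid; a token signed with the wrong secret still passes these checks.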

## 8) Source Checkpoints

### Official docs

- https://developers.zoom.us/docs/video-sdk/web/
- https://marketplacefront.zoom.us/sdk/custom/web/modules.html

### Raw docs in repo

- `raw-docs/developers.zoom.us/docs/video-sdk/web/`
- `raw-docs/marketplacefront.zoom.us/sdk/video-sdk/web/`

## 9) Field Pitfalls (Custom Flows)

- For waiting-room -> main-session transfers and browser/CSP edge cases, review:
  - `troubleshooting/common-issues.md` (section: "Real-World Integration Pitfalls (Custom Waiting Room Flows)")
