---
name: video-sdk/web
description: "Zoom Video SDK for Web - JavaScript/TypeScript integration for browser-based video sessions, real-time communication, screen sharing, recording, and live transcription"
user-invocable: false
triggers:
  - "video sdk web"
  - "custom video web"
  - "attachvideo"
  - "peer-video-state-change"
  - "web videosdk"
---

# Zoom Video SDK - Web Development

Expert guidance for developing with the Zoom Video SDK on Web. This SDK enables custom video applications in the browser with real-time video/audio, screen sharing, cloud recording, live streaming, chat, and live transcription.

This skill is for **custom video sessions**, not embedded Zoom meetings.
If the user wants a custom UI for a real Zoom meeting, route to
[../../meeting-sdk/web/component-view/SKILL.md](../../meeting-sdk/web/component-view/SKILL.md).

**Official Documentation**: https://developers.zoom.us/docs/video-sdk/web/
**API Reference**: https://marketplacefront.zoom.us/sdk/custom/web/modules.html
**Sample Repository**: https://github.com/zoom/videosdk-web-sample

## Quick Links

**New to Video SDK? Follow this path:**

1. **[SDK Architecture Pattern](concepts/sdk-architecture-pattern.md)** - Universal 3-step pattern for ANY feature
2. **[Session Join Pattern](examples/session-join-pattern.md)** - Complete working code to join a session
3. **[Video Rendering](examples/video-rendering.md)** - Display video with attachVideo()
4. **[Event Handling](examples/event-handling.md)** - Required events for video/audio

**Reference:**
- **[Singleton Hierarchy](concepts/singleton-hierarchy.md)** - 4-level SDK navigation map
- **[API Reference](references/web-reference.md)** - Methods, events, error codes
- **[SKILL.md](SKILL.md)** - Complete documentation navigation
- **[../../probe-sdk/SKILL.md](../../probe-sdk/SKILL.md)** - Optional browser/device/network readiness diagnostics before join

**Having issues?**
- Video not showing → [Video Rendering](examples/video-rendering.md) (use attachVideo, not renderVideo)
- getMediaStream() returns undefined → Call AFTER join() completes
- Quick diagnostics → [Common Issues](troubleshooting/common-issues.md)

## SDK Overview

The Zoom Video SDK for Web is a JavaScript library that provides:
- **Session Management**: Join/leave Video SDK sessions
- **Video/Audio**: Start/stop camera and microphone
- **Screen Sharing**: Share screens or browser tabs
- **Cloud Recording**: Record sessions to Zoom cloud
- **Live Streaming**: Stream to RTMP endpoints
- **Chat**: In-session messaging
- **Command Channel**: Custom command messaging
- **Live Transcription**: Real-time speech-to-text
- **Subsessions**: Breakout room support
- **Whiteboard**: Collaborative whiteboard features
- **Virtual Background**: Blur or custom image backgrounds

## Prerequisites

### System Requirements

- **Modern Browser**: Chrome 80+, Firefox 75+, Safari 14+, Edge 80+
- **Video SDK Credentials**: SDK Key and Secret from [Marketplace](https://marketplace.zoom.us/)
- **JWT Signature**: Generated on your server so the SDK Secret never reaches the browser
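
The signature passed to `client.join(...)` can be sketched as an HS256 JWT signed with the SDK Secret. This is a minimal Node.js sketch: `generateSignature` is a hypothetical helper, and the claim names (`app_key`, `tpc`, `role_type`, `version`), role values, and two-hour lifetime are assumptions to check against the official auth endpoint sample.

```javascript
// Server-side only (Node.js). The SDK Secret must not be shipped to the browser.
const crypto = require('crypto');

// Encode a JSON value as an unpadded base64url JWT segment
const encodeSegment = (value) =>
  Buffer.from(JSON.stringify(value)).toString('base64url');

// Hypothetical helper. Claim names and lifetime are ASSUMPTIONS.
function generateSignature({ sdkKey, sdkSecret, topic, role, now = Date.now() }) {
  const iat = Math.floor(now / 1000) - 30; // backdate 30s to tolerate clock skew
  const header = { alg: 'HS256', typ: 'JWT' };
  const payload = {
    app_key: sdkKey,
    tpc: topic,       // same topic string the client passes to join()
    role_type: role,  // assumed: 1 = host, 0 = participant
    version: 1,
    iat,
    exp: iat + 2 * 60 * 60, // assumed two-hour lifetime
  };

  const unsigned = `${encodeSegment(header)}.${encodeSegment(payload)}`;
  const mac = crypto.createHmac('sha256', sdkSecret).update(unsigned).digest('base64url');
  return `${unsigned}.${mac}`;
}
```

The browser would fetch this token from your own endpoint just before joining.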

### Browser Feature Requirements

```javascript
import ZoomVideo from '@zoom/videosdk';

// Check browser compatibility before init
const compatibility = ZoomVideo.checkSystemRequirements();
console.log('Audio:', compatibility.audio);
console.log('Video:', compatibility.video);
console.log('Screen:', compatibility.screen);

// Check feature support
const features = ZoomVideo.checkFeatureRequirements();
console.log('Supported:', features.supportFeatures);
console.log('Unsupported:', features.unSupportFeatures);
```

### Optional Pre-Join Diagnostics (Recommended for Reliability)

Use Probe SDK as a readiness gate before `client.join(...)` when you need to reduce failed starts:

1. Run diagnostics with [../../probe-sdk/SKILL.md](../../probe-sdk/SKILL.md).
2. Evaluate policy (`allow`, `warn`, `block`).
3. Start Video SDK join only when policy allows.

Cross-skill flow: [../../general/use-cases/probe-sdk-preflight-readiness-gate.md](../../general/use-cases/probe-sdk-preflight-readiness-gate.md)
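
The gate in steps 2 and 3 can be sketched as below. The report shape (`audio`, `video`, `screen` booleans, mirroring `checkSystemRequirements()`), the policy rules, and both function names are assumptions for illustration, not the Probe SDK's output format.

```javascript
// Hypothetical policy. ASSUMED rules: audio and video are mandatory, screen share is optional.
function evaluatePolicy({ audio, video, screen }) {
  if (!audio || !video) return 'block';
  if (!screen) return 'warn';
  return 'allow';
}

// Hypothetical gate: calls join() on 'allow', or on 'warn' once the user accepts the warning
async function joinIfReady(report, join, confirmWarning) {
  const policy = evaluatePolicy(report);
  if (policy === 'block') return { joined: false, policy };
  if (policy === 'warn' && !(await confirmWarning(report))) {
    return { joined: false, policy };
  }
  await join();
  return { joined: true, policy };
}
```

Passing `join` as a callback, for example `() => client.join(topic, signature, userName, password)`, keeps the policy testable without a live session.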

## Installation

### NPM (Recommended)

```bash
npm install @zoom/videosdk
```

```javascript
import ZoomVideo from '@zoom/videosdk';
```

### CDN (Fallback Strategy Recommended)

> **Note**: Some networks and ad blockers block `source.zoom.us`. If the SDK loads intermittently, first allowlist the domain in your environment. Use a fallback (mirror or self-hosted copy) only if your use case permits it and you can keep versions in sync.

```bash
# Download SDK locally
curl "https://source.zoom.us/videosdk/zoom-video-2.3.12.min.js" -o public/js/zoom-video-sdk.min.js
```

```html
<!-- Use local copy instead of CDN -->
<script src="js/zoom-video-sdk.min.js"></script>
```

```javascript
// CDN exports as WebVideoSDK, NOT ZoomVideo
const ZoomVideo = WebVideoSDK.default;
```
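
One way to combine the CDN with a local fallback is to try each source in order. This is a minimal sketch: `injectScript` and `loadVideoSDK` are hypothetical helpers, and it assumes the script exposes `WebVideoSDK` as a property of the global object.

```javascript
// Hypothetical helper: resolves when the script loads, rejects if it fails or is blocked
function injectScript(src) {
  return new Promise((resolve, reject) => {
    const script = document.createElement('script');
    script.src = src;
    script.onload = () => resolve();
    script.onerror = () => {
      script.remove();
      reject(new Error(`Failed to load ${src}`));
    };
    document.head.appendChild(script);
  });
}

// Hypothetical helper: returns the SDK from the first source that defines it
async function loadVideoSDK(sources, load = injectScript) {
  for (const src of sources) {
    try {
      await load(src);
      // ASSUMPTION: the bundle assigns WebVideoSDK on the global object
      if (globalThis.WebVideoSDK) return globalThis.WebVideoSDK.default;
    } catch (error) {
      console.warn(error.message);
    }
  }
  throw new Error('Zoom Video SDK could not be loaded from any source');
}
```

Call it with the CDN URL first and `js/zoom-video-sdk.min.js` second, keeping both on the same SDK version.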

## Quick Start

```javascript
import ZoomVideo from '@zoom/videosdk';

// 1. Create client (singleton - returns same instance)
const client = ZoomVideo.createClient();

// 2. Initialize SDK
await client.init('en-US', 'Global', { patchJsMedia: true });

// 3. Join session
await client.join(topic, signature, userName, password);

// 4. CRITICAL: Get stream AFTER join
const stream = client.getMediaStream();

// 5. Start media
await stream.startVideo();
await stream.startAudio();

// 6. Attach video to DOM
const videoElement = await stream.attachVideo(userId, VideoQuality.Video_360P);
document.getElementById('video-container').appendChild(videoElement);
```

## SDK Lifecycle (CRITICAL ORDER)

The SDK has a strict lifecycle. Violating it causes **silent failures**.

```
1. Create client:     client = ZoomVideo.createClient()
2. Initialize:        await client.init('en-US', 'Global', options)
3. Join session:      await client.join(topic, signature, userName, password)
4. Get stream:        stream = client.getMediaStream()  ← ONLY AFTER JOIN
5. Start media:       await stream.startVideo() / await stream.startAudio()
```

**Common Mistake:**

```javascript
// WRONG: Getting stream before joining
const stream = client.getMediaStream();  // Returns undefined!
await client.join(...);

// CORRECT: Get stream after joining
await client.join(...);
const stream = client.getMediaStream();  // Works!
```
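
Wrapping the five steps in one function makes the order hard to break and turns a missing stream into an explicit error. `startSession` is a hypothetical helper; the SDK calls inside it are the ones listed in the lifecycle.

```javascript
// Hypothetical helper: runs the lifecycle steps in the required order
async function startSession(ZoomVideo, { topic, signature, userName, password }) {
  const client = ZoomVideo.createClient();                        // 1. create
  await client.init('en-US', 'Global', { patchJsMedia: true });   // 2. initialize
  await client.join(topic, signature, userName, password);        // 3. join

  const stream = client.getMediaStream();                         // 4. get stream
  if (!stream) {
    throw new Error('Media stream unavailable: join() did not complete');
  }

  await stream.startVideo();                                      // 5. start media
  await stream.startAudio();
  return { client, stream };
}
```

Callers only receive `stream` from the resolved promise, so they cannot use it before the join finishes.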

## Critical Gotchas and Best Practices

### getMediaStream() ONLY Works After join()

The #1 issue that causes video/audio to fail:

```javascript
// WRONG
const stream = client.getMediaStream();  // undefined!
await client.join(...);

// CORRECT
await client.join(...);
const stream = client.getMediaStream();  // Works
```

### Use attachVideo() NOT renderVideo()

`renderVideo()` is **deprecated**. Use `attachVideo()`, which returns a VideoPlayer element that you append to the DOM:

```javascript
import { VideoQuality } from '@zoom/videosdk';

// CORRECT: attachVideo returns element to append
const videoElement = await stream.attachVideo(userId, VideoQuality.Video_360P);
document.getElementById('video-container').appendChild(videoElement);

// WRONG: renderVideo is deprecated
// await stream.renderVideo(canvas, userId, ...);  // Don't use!
```

### Video Rendering is Event-Driven (CRITICAL)

You MUST listen for events to properly render participant videos:

```javascript
// When another participant's video state changes
client.on('peer-video-state-change', async (payload) => {
  const { action, userId } = payload;
  
  if (action === 'Start') {
    // Participant turned on video - attach it
    const element = await stream.attachVideo(userId, VideoQuality.Video_360P);
    container.appendChild(element);
  } else if (action === 'Stop') {
    // Participant turned off video - detach it
    await stream.detachVideo(userId);
  }
});

// When participants join/leave
client.on('user-added', (payload) => {
  // New participant joined - check if their video is on
  const users = client.getAllUser();
  // Render videos for users with bVideoOn === true
});

client.on('user-removed', (payload) => {
  // Participant left - clean up their video element
  stream.detachVideo(payload[0].userId);
});
```
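
Because these events can overlap, one alternative is to route all three, plus `user-updated` (participant state updates such as mute and video), into a single reconcile step that compares the rendered tiles with `getAllUser()`. `createVideoSync` is a hypothetical helper, not an SDK API.

```javascript
// Hypothetical helper: keeps one tile per user whose bVideoOn is true (including self)
function createVideoSync({ client, stream, container, quality }) {
  const tiles = new Map(); // userId -> element returned by attachVideo()
  let queue = Promise.resolve();

  async function reconcile() {
    const wanted = new Set(
      client.getAllUser().filter((user) => user.bVideoOn).map((user) => user.userId)
    );

    // Remove tiles for users who stopped video or left
    for (const [userId, element] of tiles) {
      if (wanted.has(userId)) continue;
      tiles.delete(userId);
      element.remove();
      try {
        await stream.detachVideo(userId);
      } catch (error) {
        console.warn('detachVideo failed:', error);
      }
    }

    // Attach tiles that are missing
    for (const userId of wanted) {
      if (tiles.has(userId)) continue;
      const element = await stream.attachVideo(userId, quality);
      container.appendChild(element);
      tiles.set(userId, element);
    }
  }

  // Chain runs so overlapping events never attach the same user twice
  const sync = () => {
    queue = queue.then(reconcile).catch((error) => console.error(error));
    return queue;
  };

  for (const event of ['peer-video-state-change', 'user-added', 'user-removed', 'user-updated']) {
    client.on(event, sync);
  }
  return sync;
}
```

Calling the returned `sync()` once after `join()`, following the 500 ms delay shown in the next section, also picks up participants whose video was already on.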

### Peer Video on Mid-Session Join

**Existing participants' videos won't auto-render when you join mid-session.**

```javascript
// After joining, render existing participants' videos
const renderExistingVideos = async () => {
  // Short delay so the participant list can populate after join()
  await new Promise(resolve => setTimeout(resolve, 500));

  const users = client.getAllUser();
  const currentUserId = client.getCurrentUserInfo().userId;

  for (const user of users) {
    if (user.bVideoOn && user.userId !== currentUserId) {
      const element = await stream.attachVideo(user.userId, VideoQuality.Video_360P);
      // Assumes your UI already created a container with id "video-<userId>"
      document.getElementById(`video-${user.userId}`).appendChild(element);
    }
  }
};

await renderExistingVideos();
```

### CDN Race Condition with ES Modules

When using `<script type="module">` with CDN, the SDK may not be loaded yet:

```javascript
function waitForSDK(timeout = 10000) {
  return new Promise((resolve, reject) => {
    if (typeof WebVideoSDK !== 'undefined') {
      resolve();
      return;
    }
    const start = Date.now();
    const check = setInterval(() => {
      if (typeof WebVideoSDK !== 'undefined') {
        clearInterval(check);
        resolve();
      } else if (Date.now() - start > timeout) {
        clearInterval(check);
        reject(new Error('SDK failed to load'));
      }
    }, 100);
  });
}

await waitForSDK();
const ZoomVideo = WebVideoSDK.default;
```

### SharedArrayBuffer for HD Video

For optimal performance and HD video, configure these headers on your server:

```
Cross-Origin-Opener-Policy: same-origin
Cross-Origin-Embedder-Policy: require-corp
```

**Note:** As of v1.11.2, SharedArrayBuffer is elective (not strictly required).
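
As a minimal sketch, assuming a plain Node.js `http` server (the helper names are hypothetical), the two headers can be added to every response:

```javascript
const http = require('http');

// Hypothetical wrapper: sets COOP/COEP before delegating to your own handler
function withIsolationHeaders(handler) {
  return (req, res) => {
    res.setHeader('Cross-Origin-Opener-Policy', 'same-origin');
    res.setHeader('Cross-Origin-Embedder-Policy', 'require-corp');
    handler(req, res);
  };
}

// Hypothetical factory: call .listen(port) on the result to start serving
function createIsolatedServer(handler) {
  return http.createServer(withIsolationHeaders(handler));
}
```

In the browser, `window.crossOriginIsolated` reports whether the headers took effect; the page must also be served from a secure context (HTTPS or `localhost`). With `require-corp`, cross-origin resources load only if they opt in through CORS or `Cross-Origin-Resource-Policy`.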

### Check HD Capability Before Enabling

```javascript
const stream = client.getMediaStream();

// Check if 720p is supported
const hdSupported = stream.isSupportHDVideo();

// Get maximum video quality
const maxQuality = stream.getVideoMaxQuality();
// 0=90P, 1=180P, 2=360P, 3=720P, 4=1080P

// Start video with HD when supported, otherwise fall back to the default quality
if (hdSupported) {
  await stream.startVideo({ hd: true });
} else {
  await stream.startVideo();
}
```

### Screen Share Rendering Mode Check

```javascript
const stream = client.getMediaStream();

// Check which element type to use
if (stream.isStartShareScreenWithVideoElement()) {
  // Use video element
  const video = document.getElementById('share-video');
  await stream.startShareScreen(video as unknown as HTMLCanvasElement);
} else {
  // Use canvas element
  const canvas = document.getElementById('share-canvas');
  await stream.startShareScreen(canvas);
}
```

## Key Features

### Video Quality Enum

```javascript
import { VideoQuality } from '@zoom/videosdk';

VideoQuality.Video_90P   // 0
VideoQuality.Video_180P  // 1
VideoQuality.Video_360P  // 2 (recommended for most cases)
VideoQuality.Video_720P  // 3
VideoQuality.Video_1080P // 4
```
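
Since the enum values increase with resolution, a tile's quality can be chosen from its rendered height and then capped. `pickVideoQuality` is a hypothetical helper, and using `getVideoMaxQuality()` as the cap is an assumption for this sketch.

```javascript
// Index = VideoQuality value, entry = frame height in pixels
const QUALITY_HEIGHTS = [90, 180, 360, 720, 1080];

// Hypothetical helper: smallest quality that covers the tile, limited to maxQuality
function pickVideoQuality(tileHeight, maxQuality) {
  const index = QUALITY_HEIGHTS.findIndex((height) => height >= tileHeight);
  const wanted = index === -1 ? QUALITY_HEIGHTS.length - 1 : index;
  return Math.min(wanted, maxQuality);
}

pickVideoQuality(300, 3); // 2 (Video_360P)
pickVideoQuality(900, 3); // 3 (1080P wanted, capped at Video_720P)
```

The result can be passed as the second argument of `attachVideo()`, so small gallery tiles do not request more pixels than they display.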

### Virtual Backgrounds

```javascript
const stream = client.getMediaStream();

// Always check support first. The three calls are alternatives: each one replaces the previous setting.
if (stream.isSupportVirtualBackground()) {
  // Blur background
  await stream.updateVirtualBackgroundImage('blur');
  
  // Custom image background
  await stream.updateVirtualBackgroundImage('https://example.com/bg.jpg');
  
  // Remove virtual background
  await stream.updateVirtualBackgroundImage(undefined);
}
```

### Video Processor (Custom Effects)

The `VideoProcessor` class allows you to intercept and modify video frames:

```javascript
// video-processor-worker.js
class MyVideoProcessor extends VideoProcessor {
  processFrame(input, output) {
    const ctx = output.getContext('2d');
    ctx.drawImage(input, 0, 0);
    
    // Add overlay
    ctx.fillStyle = 'white';
    ctx.font = '24px Arial';
    ctx.fillText('Live', 20, 40);
    
    return true;
  }
}
```

### WebRTC Mode

Enable WebRTC mode for direct peer-to-peer streaming with HD video support:

```javascript
await client.init('en-US', 'Global', {
  patchJsMedia: true,
  webrtc: true  // Enable WebRTC mode
});
```

## Feature Clients

Access specialized clients from the `VideoClient` returned by `ZoomVideo.createClient()`:

| Client | Access Method | Purpose |
|--------|---------------|---------|
| **Stream** | `client.getMediaStream()` | Video, audio, screen share, devices |
| **Chat** | `client.getChatClient()` | Send/receive messages |
| **Command** | `client.getCommandClient()` | Custom commands (reactions, etc.) |
| **Recording** | `client.getRecordingClient()` | Cloud recording control |
| **Transcription** | `client.getLiveTranscriptionClient()` | Live captions |
| **LiveStream** | `client.getLiveStreamClient()` | RTMP streaming |
| **Subsession** | `client.getSubsessionClient()` | Breakout rooms |
| **Whiteboard** | `client.getWhiteboardClient()` | Collaborative whiteboard |

## Common Tasks

### Start/Stop Video

```javascript
await stream.startVideo();
await stream.stopVideo();
```

### Start/Stop Audio

```javascript
await stream.startAudio();
await stream.muteAudio();
await stream.unmuteAudio();
await stream.stopAudio();
```

### Switch Devices

```javascript
// Get available devices
const cameras = stream.getCameraList();
const mics = stream.getMicList();
const speakers = stream.getSpeakerList();

// Switch devices
await stream.switchCamera(cameraId);
await stream.switchMicrophone(micId);
await stream.switchSpeaker(speakerId);
```
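
A saved device may have been unplugged since the last session, so it helps to switch only when it is still listed. In this sketch `restoreDevices` and the `saved` object are hypothetical, and list entries are assumed to carry a `deviceId` field.

```javascript
// Hypothetical helper: restores saved devices that are still connected
async function restoreDevices(stream, saved) {
  const targets = [
    [stream.getCameraList(), saved.cameraId, (id) => stream.switchCamera(id)],
    [stream.getMicList(), saved.micId, (id) => stream.switchMicrophone(id)],
    [stream.getSpeakerList(), saved.speakerId, (id) => stream.switchSpeaker(id)],
  ];

  for (const [devices, deviceId, switchTo] of targets) {
    // ASSUMPTION: each list entry has a deviceId property
    if (devices.some((device) => device.deviceId === deviceId)) {
      await switchTo(deviceId);
    }
  }
}
```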

### Screen Sharing

```javascript
// Start sharing
await stream.startShareScreen(canvas);

// Stop sharing
await stream.stopShareScreen();

// Receive share
client.on('active-share-change', async (payload) => {
  if (payload.state === 'Active') {
    await stream.startShareView(canvas, payload.userId);
  } else {
    await stream.stopShareView();
  }
});
```

### Chat

```javascript
const chatClient = client.getChatClient();

// Send to everyone
await chatClient.send('Hello, everyone!');

// Send to specific user
await chatClient.sendToUser(userId, 'Private message');

// Receive messages
client.on('chat-on-message', (payload) => {
  console.log(`${payload.sender.name}: ${payload.message}`);
});
```

### Recording (Host Only)

```javascript
const recordingClient = client.getRecordingClient();

await recordingClient.startCloudRecording();
await recordingClient.stopCloudRecording();

client.on('recording-change', (payload) => {
  console.log('Recording status:', payload.state);
});
```

### Leave/End Session

```javascript
// Leave session (others stay)
await client.leave();

// End session for ALL participants (host only)
await client.leave(true);
```
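
To release the camera and microphone explicitly, one option is to stop local media before leaving. `leaveSession` is a hypothetical helper.

```javascript
// Hypothetical helper: best-effort media cleanup, then leave or end the session
async function leaveSession(client, stream, { endForAll = false } = {}) {
  const stops = [
    () => stream.stopShareScreen(),
    () => stream.stopVideo(),
    () => stream.stopAudio(),
  ];

  for (const stop of stops) {
    try {
      await stop();
    } catch (error) {
      console.warn('Cleanup step failed:', error);
    }
  }

  // leave(true) ends the session for all participants (host only)
  await (endForAll ? client.leave(true) : client.leave());
}
```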

## Error Handling

### Common Join Errors

| Error | Cause | Solution |
|-------|-------|----------|
| `Invalid signature` | JWT expired or malformed | Generate new signature |
| `Session does not exist` | Host hasn't started yet | Show "waiting" message, retry |
| `Permission denied` | User denied camera/mic | Request permission again |

### Example Error Handler

```javascript
try {
  await client.join(topic, signature, userName, password);
} catch (error) {
  if (error.reason?.includes('signature')) {
    // Regenerate signature and retry
  } else if (error.reason?.includes('Session')) {
    // Show "Waiting for host..." and poll
  } else if (error.reason?.includes('Permission')) {
    // Guide user to enable permissions
  }
  console.error('Join failed:', error);
}
```
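
The signature and waiting branches can be filled in as a bounded retry loop. This is a sketch: `joinWithRetry`, `fetchSignature`, `onWaiting`, and the retry limits are hypothetical, and it reuses the same `error.reason` substring checks as the handler.

```javascript
const sleep = (ms) => new Promise((resolve) => setTimeout(resolve, ms));

// Hypothetical helper. fetchSignature() is ASSUMED to call your own auth endpoint.
async function joinWithRetry(client, {
  topic,
  userName,
  password,
  fetchSignature,
  onWaiting = () => {},
  maxAttempts = 5, // assumed limit
  delayMs = 3000,  // assumed polling interval
}) {
  let signature = await fetchSignature();

  for (let attempt = 1; ; attempt++) {
    try {
      return await client.join(topic, signature, userName, password);
    } catch (error) {
      if (attempt >= maxAttempts) throw error;
      const reason = error.reason ?? '';

      if (reason.includes('signature')) {
        signature = await fetchSignature(); // retry with a fresh token
      } else if (reason.includes('Session')) {
        onWaiting(attempt);                 // e.g. show "Waiting for host..."
        await sleep(delayMs);
      } else {
        throw error;                        // permission and unknown errors go to the caller
      }
    }
  }
}
```

Permission errors are rethrown because retrying cannot fix them until the user changes a browser setting.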

## Browser Compatibility

| Feature | Chrome | Firefox | Safari | Edge |
|---------|--------|---------|--------|------|
| Video | 80+ | 75+ | 14+ | 80+ |
| Audio | 80+ | 75+ | 14+ | 80+ |
| Screen Share | 80+ | 75+ | 15+ | 80+ |
| Virtual BG | 80+ | 90+ | - | 80+ |

**Safari Notes:**
- Virtual background not supported
- Screen sharing requires macOS 15+

## CORS Errors (Telemetry)

**CORS errors to `log-external-gateway.zoom.us` are harmless.**

These are caused by COOP/COEP headers blocking telemetry requests. They don't affect SDK functionality.

## Complete Documentation Library

### Core Concepts
- **[SDK Architecture Pattern](concepts/sdk-architecture-pattern.md)** - Universal 3-step pattern for ANY feature
- **[Singleton Hierarchy](concepts/singleton-hierarchy.md)** - 4-level navigation guide

### Complete Examples
- **[Session Join Pattern](examples/session-join-pattern.md)** - JWT auth + session join with full code
- **[Video Rendering](examples/video-rendering.md)** - attachVideo() patterns
- **[Screen Share](examples/screen-share.md)** - Send and receive screen shares
- **[Event Handling](examples/event-handling.md)** - Required events
- **[Chat](examples/chat.md)** - In-session messaging
- **[Command Channel](examples/command-channel.md)** - Custom signaling between participants
- **[Recording](examples/recording.md)** - Cloud recording control
- **[Transcription](examples/transcription.md)** - Live captions

### Framework Integrations
- **[React Hooks](examples/react-hooks.md)** - Official @zoom/videosdk-react library
- **[Framework Integrations](examples/framework-integrations.md)** - Next.js, Vue/Nuxt patterns

### Troubleshooting
- **[Common Issues](troubleshooting/common-issues.md)** - Quick diagnostics & error codes

### References
- **[API Reference](references/web-reference.md)** - Complete method signatures
- **[Events Reference](references/events-reference.md)** - All event types
- **[SKILL.md](SKILL.md)** - Complete navigation guide

## Official Sample Repositories

| Type | Repository |
|------|------------|
| Web Sample | [videosdk-web-sample](https://github.com/zoom/videosdk-web-sample) |
| React SDK | [videosdk-react](https://github.com/zoom/videosdk-react) |
| Next.js | [videosdk-nextjs-quickstart](https://github.com/zoom/videosdk-nextjs-quickstart) |
| Vue/Nuxt | [videosdk-vue-nuxt-quickstart](https://github.com/zoom/videosdk-vue-nuxt-quickstart) |
| Auth Endpoint | [videosdk-auth-endpoint-sample](https://github.com/zoom/videosdk-auth-endpoint-sample) |
| UI Toolkit | [videosdk-zoom-ui-toolkit-react-sample](https://github.com/zoom/videosdk-zoom-ui-toolkit-react-sample) |

## Resources

- **Official Docs**: https://developers.zoom.us/docs/video-sdk/web/
- **API Reference**: https://marketplacefront.zoom.us/sdk/custom/web/modules.html
- **Dev Forum**: https://devforum.zoom.us/
- **GitHub Samples**: https://github.com/zoom/videosdk-web-sample

---

**Need help?** Start with [SKILL.md](SKILL.md) for complete navigation.


# Zoom Video SDK Web - Complete Documentation Index

## Quick Start Path

**If you're new to the SDK, follow this order:**

1. **Read the architecture pattern** → [concepts/sdk-architecture-pattern.md](concepts/sdk-architecture-pattern.md)
   - Universal formula: Create Client → Init → Join → Get Stream → Use
   - Once you understand this, you can implement any feature

2. **Implement session join** → [examples/session-join-pattern.md](examples/session-join-pattern.md)
   - Complete working JWT + session join code

3. **Listen to events** → [examples/event-handling.md](examples/event-handling.md)
   - **CRITICAL**: The SDK is event-driven, you must listen for events

4. **Implement video** → [examples/video-rendering.md](examples/video-rendering.md)
   - Use attachVideo(), NOT renderVideo()

5. **Troubleshoot any issues** → [troubleshooting/common-issues.md](troubleshooting/common-issues.md)
   - Quick diagnostic checklist
   - Error code tables

---

## Documentation Structure

```
video-sdk/web/
├── SKILL.md                           # This file - overview and navigation guide
├── RUNBOOK.md                         # 5-minute preflight and debugging checklist
│
├── concepts/                          # Core architectural patterns
│   ├── sdk-architecture-pattern.md   # Universal formula for ANY feature
│   └── singleton-hierarchy.md        # 4-level navigation guide
│
├── examples/                          # Complete working code
│   ├── session-join-pattern.md       # JWT auth + session join
│   ├── video-rendering.md            # attachVideo() patterns
│   ├── screen-share.md               # Send and receive screen shares
│   ├── event-handling.md             # Required events
│   ├── chat.md                       # Chat implementation
│   ├── command-channel.md            # Command channel messaging
│   ├── recording.md                  # Cloud recording control
│   ├── transcription.md              # Live transcription/captions
│   ├── react-hooks.md                # Official @zoom/videosdk-react library
│   └── framework-integrations.md     # Next.js, Vue/Nuxt, ZFG patterns
│
├── troubleshooting/                   # Problem solving guides
│   └── common-issues.md              # Quick diagnostic workflow
│
└── references/                        # Reference documentation
    ├── web-reference.md              # API hierarchy, methods, error codes
    └── events-reference.md           # All event types
```

---

## By Use Case

### I want to build a video app
1. [SDK Architecture Pattern](concepts/sdk-architecture-pattern.md) - Understand the pattern
2. [Session Join Pattern](examples/session-join-pattern.md) - Join sessions
3. [Video Rendering](examples/video-rendering.md) - Display video
4. [Event Handling](examples/event-handling.md) - Listen for video events

### I'm getting runtime errors
1. [Common Issues](troubleshooting/common-issues.md) - Error code tables
2. "getMediaStream() returns undefined" → Call AFTER join() completes

### I want to receive screen shares
1. [Screen Share](examples/screen-share.md) - startShareView() patterns
2. [Event Handling](examples/event-handling.md) - active-share-change event

### I want to send screen shares
1. [Screen Share](examples/screen-share.md) - startShareScreen() patterns
2. Check isStartShareScreenWithVideoElement() for element type

### I want to use chat
1. [Chat](examples/chat.md) - Send/receive messages
2. Call getChatClient() to access the ChatClient

### I want to record sessions
1. [Recording](examples/recording.md) - Cloud recording (host only)
2. Call getRecordingClient() to access the RecordingClient

### I want to use live transcription
1. [Transcription](examples/transcription.md) - Enable live captions
2. Call getLiveTranscriptionClient() to access the LiveTranscriptionClient

### I want to use command channel
1. [Command Channel](examples/command-channel.md) - Custom signaling between participants
2. Must call getCommandClient() AFTER join()

### I want to implement a specific feature
1. [SDK Architecture Pattern](concepts/sdk-architecture-pattern.md) - **START HERE!**
2. [Singleton Hierarchy](concepts/singleton-hierarchy.md) - Navigate to the feature
3. [API Reference](references/web-reference.md) - Method signatures

### I'm using React
1. [React Hooks](examples/react-hooks.md) - Official @zoom/videosdk-react library
2. Provides hooks: useSession, useSessionUsers, useVideoState, useAudioState
3. Pre-built components: VideoPlayerComponent, ScreenSharePlayerComponent

### I'm using Next.js or Vue/Nuxt
1. [Framework Integrations](examples/framework-integrations.md) - SSR considerations
2. Server-side JWT generation patterns
3. Client-side only SDK usage

---

## Most Critical Documents

### 1. SDK Architecture Pattern (MASTER DOCUMENT)
**[concepts/sdk-architecture-pattern.md](concepts/sdk-architecture-pattern.md)**

The universal 5-step pattern:
1. Create client
2. Initialize SDK
3. Join session
4. Get stream
5. Use features + listen to events

### 2. Common Issues (MOST COMMON PROBLEMS)
**[troubleshooting/common-issues.md](troubleshooting/common-issues.md)**

Common issues:
- getMediaStream() returns undefined
- Video not displaying
- renderVideo() deprecated

### 3. Singleton Hierarchy (NAVIGATION MAP)
**[concepts/singleton-hierarchy.md](concepts/singleton-hierarchy.md)**

4-level deep navigation showing how to reach every feature.

---

## Key Learnings

### Critical Discoveries

1. **getMediaStream() ONLY works after join()**
   - The stream object is not available until the session is joined
   - See: [SDK Architecture Pattern](concepts/sdk-architecture-pattern.md)

2. **Use attachVideo() NOT renderVideo()**
   - renderVideo() is deprecated
   - attachVideo() returns a VideoPlayer element to append to DOM
   - See: [Video Rendering](examples/video-rendering.md)

3. **The SDK is Event-Driven**
   - You MUST listen for events to render participant videos
   - Key events: peer-video-state-change, user-added, user-removed
   - See: [Event Handling](examples/event-handling.md)

4. **Peer Videos on Mid-Session Join**
   - Existing participants' videos won't auto-render
   - Iterate over getAllUser() and call attachVideo() for each user whose video is on
   - See: [Video Rendering](examples/video-rendering.md)

5. **CDN vs NPM**
   - CDN exports as `WebVideoSDK.default`, not `ZoomVideo`
   - Some networks/ad blockers may block `source.zoom.us` - allowlist or use a permitted fallback strategy
   - See: [Session Join Pattern](examples/session-join-pattern.md)

6. **SharedArrayBuffer for HD**
   - Required for 720p/1080p video
   - Need COOP/COEP headers on server
   - Check with `stream.isSupportHDVideo()`

7. **Screen Share Element Type**
   - Check `isStartShareScreenWithVideoElement()` for correct element type
   - See: [Screen Share](examples/screen-share.md)

8. **Command Channel Setup Order**
   - Must call getCommandClient() AFTER client.join()
   - Register listeners AFTER join, not before
   - Web uses getCommandClient() not getCmdChannel()
   - See: [Command Channel](examples/command-channel.md)

9. **Command Channel is Session-Scoped**
   - Does NOT span across different sessions
   - Both sender and receiver must be in the same session
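
The command channel setup order can be sketched as a small dispatcher that is created only after `join()` resolves. `setupCommands` and the JSON envelope are hypothetical, and the `command-channel-message` event name, its `text`/`senderId` fields, and broadcast via `send(text)` are assumptions to confirm in the [Command Channel](examples/command-channel.md) example.

```javascript
// Hypothetical helper. Call it AFTER client.join() has resolved.
// handlers: Map of command type -> (data, senderId) => void
function setupCommands(client, handlers) {
  const commandClient = client.getCommandClient();

  // ASSUMPTION: event name and payload fields (text, senderId)
  client.on('command-channel-message', (payload) => {
    let message;
    try {
      message = JSON.parse(payload.text);
    } catch {
      return; // ignore messages that are not valid JSON
    }
    handlers.get(message?.type)?.(message.data, payload.senderId);
  });

  // ASSUMPTION: send(text) with no recipient broadcasts to the session
  return (type, data) => commandClient.send(JSON.stringify({ type, data }));
}
```

The returned function sends typed commands, for example `sendCommand('reaction', { emoji: 'clap' })`.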

---

## Quick Reference

### "getMediaStream() returns undefined"
→ Call AFTER join() completes

### "Video not showing"
→ [Video Rendering](examples/video-rendering.md) - Use attachVideo(), check events

### "renderVideo() doesn't work"
→ [Video Rendering](examples/video-rendering.md) - Use attachVideo() instead

### "How do I implement [feature]?"
→ [SDK Architecture Pattern](concepts/sdk-architecture-pattern.md)

### "How do I navigate to [client]?"
→ [Singleton Hierarchy](concepts/singleton-hierarchy.md)

### "What does this error code mean?"
→ [Common Issues](troubleshooting/common-issues.md)

---

## Document Version

Based on **Zoom Video SDK for Web v2.3.x**

---

**Happy coding!**

Remember: every feature follows the [SDK Architecture Pattern](concepts/sdk-architecture-pattern.md) (create, init, join, get stream, use). Read it first!

## Operations

- [RUNBOOK.md](RUNBOOK.md) - 5-minute preflight and debugging checklist.
