# SDK Architecture Pattern: Universal Formula

## Overview

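The Zoom Video SDK for Web uses the same lifecycle for every feature: create a client, initialize it, join a session, get the media stream, then call feature methods and listen for events. Once you know this sequence, you can apply it to any feature.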

## The Universal 5-Step Pattern

```
1. Create Client    →  client = ZoomVideo.createClient()
2. Initialize SDK   →  await client.init(language, dependentAssets, options)
3. Join Session     →  await client.join(topic, signature, userName, password)
4. Get Stream       →  stream = client.getMediaStream()  ← ONLY AFTER JOIN!
5. Use Features     →  await stream.startVideo() + client.on('event', handler)
```

## Step-by-Step Breakdown

### Step 1: Create Client (Singleton)

```javascript
import ZoomVideo from '@zoom/videosdk';

// Creates a singleton client - returns same instance if called multiple times
const client = ZoomVideo.createClient();
```

**Key Points:**
- The client is a **singleton** - calling `createClient()` multiple times returns the same instance
- This is the entry point for the entire SDK
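
Because every module receives the same client, setup work such as `init()` only needs to run once. A minimal sketch of one way to arrange that, assuming `ZoomVideo` is the default export of `@zoom/videosdk` passed in as an argument; `createClientAccessor` is a hypothetical helper, not an SDK function:

```javascript
// Hypothetical helper (not part of the SDK): shares one initialized client.
function createClientAccessor(ZoomVideo) {
  let ready = null; // Cached promise that resolves to the initialized client

  return function getClient() {
    if (ready === null) {
      const client = ZoomVideo.createClient();
      ready = client
        .init('en-US', 'Global', { patchJsMedia: true })
        .then(() => client)
        .catch((error) => {
          ready = null; // Allow a later call to retry after a failed init
          throw error;
        });
    }
    return ready;
  };
}
```

Caching the promise (rather than a boolean flag) means callers that arrive while `init()` is still pending wait on the same operation instead of starting a second one.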

### Step 2: Initialize SDK

```javascript
await client.init('en-US', 'Global', { 
  patchJsMedia: true,
  // webrtc: true  // Optional: Enable WebRTC mode for HD
});
```

**Parameters:**
- `language`: Language code (e.g., 'en-US', 'zh-CN')
- `dependentAssets`: Asset source ('Global', 'CDN', 'CN', or custom path)
- `options`: Optional settings

**Asset Sources:**
- `'Global'`: `https://source.zoom.us/videosdk/{version}/lib/` (default)
- `'CDN'`: `https://dmogdx0jrul3u.cloudfront.net/videosdk/{version}/lib/`
- `'CN'`: `https://jssdk.zoomus.cn/videosdk/{version}/lib`
- Custom: Full path to self-hosted assets
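
The mapping above can be expressed as a small lookup, which may help when checking which host the browser should be fetching assets from. This is a sketch for debugging, not the SDK's internal logic; `resolveAssetBase` is a hypothetical helper and `'1.2.3'` is a placeholder version:

```javascript
// URL templates copied from the asset source list
const ASSET_TEMPLATES = new Map([
  ['Global', 'https://source.zoom.us/videosdk/{version}/lib/'],
  ['CDN', 'https://dmogdx0jrul3u.cloudfront.net/videosdk/{version}/lib/'],
  ['CN', 'https://jssdk.zoomus.cn/videosdk/{version}/lib'],
]);

// Hypothetical helper: named sources expand to a URL, anything else is a custom path
function resolveAssetBase(version, dependentAssets = 'Global') {
  const template = ASSET_TEMPLATES.get(dependentAssets);
  return template ? template.replace('{version}', version) : dependentAssets;
}

// '1.2.3' is a placeholder version number
console.log(resolveAssetBase('1.2.3')); // https://source.zoom.us/videosdk/1.2.3/lib/
```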

### Step 3: Join Session

```javascript
await client.join(topic, signature, userName, password);
```

**Parameters:**
- `topic`: Session name (must match the JWT's `tpc` claim)
- `signature`: Video SDK JWT generated by your server
- `userName`: Display name for the user
- `password`: Optional session password

**Important Notes:**
- Session begins when first user joins
- Host is user with `role=1` in JWT
- Password is required for all users if set by host
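
Since `topic` must match the JWT's `tpc` value, a pre-flight check can surface a mismatch before `join()` is called. A minimal sketch, assuming a standard three-part JWT; both helpers are hypothetical, and they only decode the payload without verifying the signature:

```javascript
// Hypothetical helper: decodes the payload only, does NOT verify the signature
function decodeJwtPayload(jwt) {
  const segment = jwt.split('.')[1];
  if (!segment) throw new Error('Malformed JWT');

  // JWT segments are base64url; convert to padded base64 for atob()
  const base64 = segment.replace(/-/g, '+').replace(/_/g, '/');
  const padded = base64.padEnd(Math.ceil(base64.length / 4) * 4, '=');
  const bytes = Uint8Array.from(atob(padded), (char) => char.charCodeAt(0));
  return JSON.parse(new TextDecoder().decode(bytes));
}

// Hypothetical helper: throws when topic and the tpc claim differ
function assertTopicMatches(topic, signature) {
  const { tpc } = decodeJwtPayload(signature);
  if (tpc !== topic) {
    throw new Error(`Topic "${topic}" does not match JWT tpc "${tpc}"`);
  }
}
```

Call `assertTopicMatches(topic, signature)` immediately before `client.join()` to get a clear local error message.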

### Step 4: Get Stream (CRITICAL TIMING!)

```javascript
// ONLY call after join() completes!
const stream = client.getMediaStream();
```

**THE #1 MISTAKE:**
```javascript
// WRONG - stream will be undefined!
const stream = client.getMediaStream();
await client.join(...);

// CORRECT - get stream after join
await client.join(...);
const stream = client.getMediaStream();
```
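
One way to make this mistake hard to repeat is to hide the stream behind an accessor that fails loudly until `join()` has resolved. A minimal sketch, assuming `client` is an initialized SDK client; `createSession` and `getStream` are hypothetical names:

```javascript
// Hypothetical wrapper: the stream is only reachable between join and leave
function createSession(client) {
  let stream = null;

  return {
    async join(topic, signature, userName, password) {
      await client.join(topic, signature, userName, password);
      stream = client.getMediaStream(); // Runs only after join() resolves
    },
    async leave() {
      await client.leave();
      stream = null; // Drop the reference once the session ends
    },
    getStream() {
      if (stream === null) {
        throw new Error('Media stream is unavailable: join the session first');
      }
      return stream;
    },
  };
}
```

With this wrapper, a call made too early produces an explicit error instead of a confusing failure on an unusable `stream` later.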

### Step 5: Use Features + Listen to Events

```javascript
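import { VideoQuality } from '@zoom/videosdk';

// Elements returned by attachVideo() must be placed inside a <video-player-container>
const container = document.querySelector('video-player-container');

// Start video
await stream.startVideo();

// Start audio
await stream.startAudio();

// Attach your own video to the DOM
const { userId } = client.getCurrentUserInfo();
const videoElement = await stream.attachVideo(userId, VideoQuality.Video_360P);
container.appendChild(videoElement);

// CRITICAL: Listen for events to render other participants
client.on('peer-video-state-change', async (payload) => {
  if (payload.action === 'Start') {
    const element = await stream.attachVideo(payload.userId, VideoQuality.Video_360P);
    container.appendChild(element);
  } else {
    // detachVideo() returns the element(s); remove them from the DOM yourself
    const detached = await stream.detachVideo(payload.userId);
    [].concat(detached ?? []).forEach((el) => el.remove());
  }
});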
```
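
The handler is async, so a participant toggling their camera quickly could trigger a detach while the previous attach is still pending. A sketch that queues events per user to keep them in order, assuming `detachVideo()` resolves to one element or an array of elements; `createVideoStateHandler` is a hypothetical helper:

```javascript
// Hypothetical helper: processes video events for each user in arrival order
function createVideoStateHandler(stream, container, quality) {
  const queues = new Map(); // userId -> promise for that user's last operation

  async function apply({ action, userId }) {
    if (action === 'Start') {
      container.appendChild(await stream.attachVideo(userId, quality));
    } else {
      // Assumption: resolves to one element or an array of elements
      const detached = await stream.detachVideo(userId);
      [].concat(detached ?? []).forEach((element) => element.remove());
    }
  }

  return function handle(payload) {
    const previous = queues.get(payload.userId) ?? Promise.resolve();
    const next = previous
      .then(() => apply(payload))
      .catch((error) => console.error('Video update failed:', error));
    queues.set(payload.userId, next);
    return next;
  };
}
```

Register it with `client.on('peer-video-state-change', createVideoStateHandler(stream, container, VideoQuality.Video_360P))`. Events for different users still run concurrently.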

## Complete Working Example

```javascript
import ZoomVideo, { VideoQuality } from '@zoom/videosdk';

// Initialize state
let client = null;
let stream = null;

async function initializeSDK() {
  // Step 1: Create client
  client = ZoomVideo.createClient();
  
  // Step 2: Initialize
  await client.init('en-US', 'Global', { patchJsMedia: true });
  
  console.log('SDK initialized');
}

async function joinSession(topic, signature, userName) {
  // Step 3: Join session
  await client.join(topic, signature, userName);
  
  // Step 4: Get stream (AFTER join!)
  stream = client.getMediaStream();
  
  // Step 5: Set up event listeners
  setupEventListeners();
  
  // Start own media
  await stream.startVideo();
  await stream.startAudio();
  
  // Render own video
  const currentUser = client.getCurrentUserInfo();
  const myVideoElement = await stream.attachVideo(
    currentUser.userId, 
    VideoQuality.Video_360P
  );
  document.getElementById('my-video').appendChild(myVideoElement);
  
  // Render existing participants
  await renderExistingParticipants();
}

function setupEventListeners() {
  // Participant video changes
  client.on('peer-video-state-change', async (payload) => {
    const { action, userId } = payload;
    if (action === 'Start') {
      const element = await stream.attachVideo(userId, VideoQuality.Video_360P);
      document.getElementById(`video-${userId}`).appendChild(element);
    } else {
      await stream.detachVideo(userId);
    }
  });
  
  // New participant joined
  client.on('user-added', (payload) => {
    console.log('User joined:', payload);
    // Create UI container for new user
  });
  
  // Participant left
  client.on('user-removed', (payload) => {
    console.log('User left:', payload);
    // Clean up UI for user
    stream.detachVideo(payload[0].userId);
  });
  
  // Connection state
  client.on('connection-change', (payload) => {
    console.log('Connection state:', payload.state);
  });
}

async function renderExistingParticipants() {
  // Small delay to ensure all participants are loaded
  await new Promise(resolve => setTimeout(resolve, 500));
  
  const users = client.getAllUser();
  const currentUserId = client.getCurrentUserInfo().userId;
  
  for (const user of users) {
    if (user.bVideoOn && user.userId !== currentUserId) {
      const element = await stream.attachVideo(user.userId, VideoQuality.Video_360P);
      document.getElementById(`video-${user.userId}`).appendChild(element);
    }
  }
}

async function leaveSession() {
  await client.leave();
  console.log('Left session');
}

// Usage
initializeSDK().then(() => {
  joinSession('my-session', 'JWT_TOKEN', 'User Name');
});
```
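
The fixed 500 ms delay is a heuristic, and a participant handled by both the event listener and `renderExistingParticipants()` could be attached twice. One alternative is a reconcile step that compares the participant list with what is already rendered. A sketch under the assumption that `getAllUser()` reflects current video state; `syncRemoteVideos`, `rendered`, and `getContainer` are hypothetical names:

```javascript
// Hypothetical helper: brings rendered videos in line with the participant list.
// rendered: Map of userId -> element, getContainer: userId -> parent element
async function syncRemoteVideos(client, stream, rendered, getContainer, quality) {
  const selfId = client.getCurrentUserInfo().userId;
  const wanted = new Set(
    client
      .getAllUser()
      .filter((user) => user.bVideoOn && user.userId !== selfId)
      .map((user) => user.userId)
  );

  // Remove videos for users who left or turned their camera off
  for (const [userId, element] of rendered) {
    if (!wanted.has(userId)) {
      await stream.detachVideo(userId);
      element.remove();
      rendered.delete(userId);
    }
  }

  // Attach videos that are on but not yet rendered
  for (const userId of wanted) {
    if (!rendered.has(userId)) {
      const element = await stream.attachVideo(userId, quality);
      getContainer(userId).appendChild(element);
      rendered.set(userId, element);
    }
  }
}
```

Sequential calls are idempotent, so the same function can run after joining and after participant events. Overlapping calls are not guarded here; let one finish before starting the next.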

## Feature-Specific Patterns

### Video

```javascript
// Start/stop own camera
await stream.startVideo();
await stream.stopVideo();

// Attach/detach video
const element = await stream.attachVideo(userId, VideoQuality.Video_360P);
await stream.detachVideo(userId);

// Switch camera
await stream.switchCamera(deviceId);
```
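
Starting the camera and rendering it are separate calls, so a camera button typically pairs them. A minimal sketch using only the methods listed above; `createCameraToggle` is a hypothetical helper that tracks state locally:

```javascript
// Hypothetical helper: resolves to true when the camera ends up on, false when off
function createCameraToggle(client, stream, container, quality) {
  let selfView = null; // The attached element while the camera is on

  return async function toggleCamera() {
    const { userId } = client.getCurrentUserInfo();

    if (selfView === null) {
      await stream.startVideo(); // Start capture first, then render it
      selfView = await stream.attachVideo(userId, quality);
      container.appendChild(selfView);
      return true;
    }

    await stream.stopVideo();
    await stream.detachVideo(userId);
    selfView.remove(); // Clear the element from the DOM
    selfView = null;
    return false;
  };
}
```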

### Audio

```javascript
// Start/stop audio
await stream.startAudio();
await stream.stopAudio();

// Mute/unmute
await stream.muteAudio();
await stream.unmuteAudio();

// Switch microphone/speaker
await stream.switchMicrophone(micId);
await stream.switchSpeaker(speakerId);
```
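
A mute button can wrap the two calls and update its state only after the SDK call succeeds. A minimal sketch, assuming audio has already been started and that mute state changes only through this control; `createMuteToggle` is a hypothetical helper:

```javascript
// Hypothetical helper: resolves to the new muted state.
// Assumption: nothing else (such as a host action) changes the mute state.
function createMuteToggle(stream, initiallyMuted = false) {
  let muted = initiallyMuted;

  return async function toggleMute() {
    if (muted) {
      await stream.unmuteAudio();
    } else {
      await stream.muteAudio();
    }
    muted = !muted; // Skipped if the call above rejects, so the UI stays accurate
    return muted;
  };
}
```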

### Screen Share

```javascript
// Start sharing
await stream.startShareScreen(canvas);

// Stop sharing
await stream.stopShareScreen();

// Receive share (event-driven)
client.on('active-share-change', async (payload) => {
  if (payload.state === 'Active') {
    await stream.startShareView(canvas, payload.userId);
  } else {
    await stream.stopShareView();
  }
});
```
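
Depending on the browser, `startShareScreen()` may expect a `<video>` element rather than a `<canvas>`. A sketch that picks the element at runtime, assuming the stream exposes `isStartShareScreenWithVideoElement()` in your SDK version (check the API reference); `startSharing` is a hypothetical helper:

```javascript
// Hypothetical helper: resolves to the element used for the share preview
async function startSharing(stream, videoElement, canvasElement) {
  // Assumption: this capability check exists in the installed SDK version
  const target = stream.isStartShareScreenWithVideoElement()
    ? videoElement
    : canvasElement;

  await stream.startShareScreen(target);
  return target;
}
```

Keeping both elements in the page and showing only the returned one avoids browser sniffing.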

### Feature Clients

```javascript
// Chat
const chatClient = client.getChatClient();
await chatClient.send('Hello!');

// Recording
const recordingClient = client.getRecordingClient();
await recordingClient.startCloudRecording();

// Transcription
const transcriptionClient = client.getLiveTranscriptionClient();
await transcriptionClient.startLiveTranscription();

// Command channel
const commandClient = client.getCommandClient();
await commandClient.send(JSON.stringify({ type: 'reaction', emoji: '👍' }));
```
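
The command channel example sends a JSON string, so the receiver has to parse it and route on `type`. A minimal sketch of the receiving side, assuming a `command-channel-message` event whose payload carries the string in `text`; `dispatchCommand` and `listenForCommands` are hypothetical helpers:

```javascript
// Hypothetical helper: returns true if a handler processed the message.
// handlers: Map of command type -> function
function dispatchCommand(text, handlers) {
  let command;
  try {
    command = JSON.parse(text);
  } catch {
    return false; // Ignore messages that are not valid JSON
  }

  const handler = handlers.get(command?.type);
  if (!handler) return false; // Ignore unknown command types
  handler(command);
  return true;
}

// Assumption: event name and payload.text match the installed SDK version
function listenForCommands(client, handlers) {
  client.on('command-channel-message', (payload) => {
    dispatchCommand(payload.text, handlers);
  });
}
```

For example, `listenForCommands(client, new Map([['reaction', (cmd) => console.log(cmd.emoji)]]))` logs each incoming reaction.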

## Error Handling Pattern

```javascript
try {
  await client.join(topic, signature, userName, password);
} catch (error) {
  switch (error.type) {
    case 'INVALID_PARAMETERS':
      console.error('Invalid join parameters:', error.reason);
      break;
    case 'INVALID_OPERATION':
      console.error('Duplicate operation:', error.reason);
      break;
    case 'INTERNAL_ERROR':
      console.error('Service unavailable:', error.reason);
      break;
    default:
      console.error('Join failed:', error);
  }
}
```
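
Of these error types, only `INTERNAL_ERROR` (service unavailable) is plausibly transient; retrying with the same invalid parameters will fail again. A sketch of retrying with exponential backoff, assuming `INTERNAL_ERROR` is safe to retry; `joinWithRetry` and its default values are hypothetical:

```javascript
// Hypothetical helper: retries join() only on INTERNAL_ERROR.
// joinArgs: [topic, signature, userName, password]
async function joinWithRetry(client, joinArgs, { attempts = 3, baseDelayMs = 500 } = {}) {
  for (let attempt = 1; ; attempt++) {
    try {
      return await client.join(...joinArgs);
    } catch (error) {
      // Assumption: other error types are not fixed by retrying
      if (error.type !== 'INTERNAL_ERROR' || attempt >= attempts) throw error;

      // Exponential backoff: baseDelayMs, then 2x, then 4x, and so on
      const delayMs = baseDelayMs * 2 ** (attempt - 1);
      await new Promise((resolve) => setTimeout(resolve, delayMs));
    }
  }
}
```

The final error is rethrown unchanged, so it can still be handled by the `switch` on `error.type`.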

## Key Insights

1. **Lifecycle is Strict**: Create → Init → Join → Get Stream
2. **Stream After Join**: NEVER call `getMediaStream()` before `join()` completes
3. **Event-Driven**: Listen for events to render participant videos
4. **Singleton Pattern**: Client is a singleton, Stream is obtained from client
5. **Async Everything**: All SDK operations are async, use await

## Related Documentation

- [Singleton Hierarchy](singleton-hierarchy.md) - 4-level navigation guide
- [Video Rendering](../examples/video-rendering.md) - attachVideo() patterns
- [Event Handling](../examples/event-handling.md) - Required events

---

**TL;DR**: Create client → Init → Join → Get stream → Use + listen to events. The stream is ONLY available after `join()` completes.
