# Singleton Hierarchy: Navigation Guide

## Overview

The Zoom Video SDK for Web uses a **service locator pattern**: a tree of objects that you navigate from the root `ZoomVideo` module down to the feature you need. You don't construct feature objects yourself; you call getters such as `getMediaStream()` to reach them.

```
You want to...              You navigate to...
─────────────────────────────────────────────────────
Start your camera           client.getMediaStream() → stream.startVideo()
Mute audio                  client.getMediaStream() → stream.muteAudio()
Attach video                client.getMediaStream() → stream.attachVideo(userId, quality)
Send chat message           client.getChatClient() → chatClient.send(message)
Start screen share          client.getMediaStream() → stream.startShareScreen(canvas)
Start recording             client.getRecordingClient() → recordingClient.startCloudRecording()
```
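
A minimal sketch of the same idea in code, assuming `client` is a `VideoClient` that has already joined a session. The `actions` object and its key names are hypothetical; the SDK calls are the ones listed above.

```javascript
// `actions` is a hypothetical lookup table, not part of the SDK.
// Each entry starts at the client and walks to the object that owns the method.
const actions = {
  startCamera: (client) => client.getMediaStream().startVideo(),
  mute: (client) => client.getMediaStream().muteAudio(),
  attach: (client, userId, quality) =>
    client.getMediaStream().attachVideo(userId, quality),
  record: (client) => client.getRecordingClient().startCloudRecording(),
};
```

Nothing here uses `new`. Each entry navigates when it is called, e.g. `await actions.startCamera(client)`, rather than when the table is defined.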

---

## Complete Hierarchy (4 Levels Deep)

```
Level 0: Global Module
│
└─► ZoomVideo ──────────────────────────────────────────────────► Default Export
    │
    ├─► Static Methods (Before Session)
    │   ├── createClient()               → VideoClient (singleton)
    │   ├── destroyClient()              → Promise<void>
    │   ├── checkSystemRequirements()    → MediaCompatibility
    │   ├── checkFeatureRequirements()   → SupportFeatures
    │   ├── getDevices(skip?)            → Promise<MediaDeviceInfo[]>
    │   ├── preloadDependentAssets(path) → void
    │   ├── createLocalVideoTrack(id?)   → LocalVideoTrack
    │   ├── createLocalAudioTrack(id?)   → LocalAudioTrack
    │   └── VERSION                      → string
    │
    └─► Level 1: VideoClient (The Root Singleton)
        │
        ├─► Session Lifecycle
        │   ├── init(language, assets, options)   → ExecutedResult
        │   ├── join(topic, token, name, pass)    → ExecutedResult
        │   ├── leave(end?)                       → ExecutedResult
        │   ├── on(event, callback)               → void
        │   └── off(event, callback)              → void
        │
        ├─► Participant Info
        │   ├── getAllUser()              → Participant[]
        │   ├── getCurrentUserInfo()      → Participant
        │   ├── getUser(userId)           → Participant | undefined
        │   ├── getSessionHost()          → Participant | undefined
        │   ├── getSessionInfo()          → SessionInfo
        │   ├── isHost()                  → boolean
        │   ├── isManager()               → boolean
        │   └── isOriginalHost()          → boolean
        │
        ├─► Host Controls
        │   ├── makeHost(userId)          → ExecutedResult
        │   ├── makeManager(userId)       → ExecutedResult
        │   ├── revokeManager(userId)     → ExecutedResult
        │   ├── removeUser(userId)        → ExecutedResult
        │   ├── changeName(name, userId?) → ExecutedResult
        │   └── reclaimHost()             → ExecutedResult
        │
        ├─► Level 2: Media Stream (MAIN INTERFACE)
        │   │
        │   └── getMediaStream()          → Stream
        │       │
        │       ├─► Video Functions
        │       │   ├── startVideo(options?)            → ExecutedResult
        │       │   ├── stopVideo()                     → ExecutedResult
        │       │   ├── attachVideo(userId, quality)    → VideoPlayer
        │       │   ├── detachVideo(userId, element?)   → VideoPlayer | VideoPlayer[]
        │       │   ├── renderVideo(canvas, userId, ...) → ExecutedResult [DEPRECATED]
        │       │   ├── stopRenderVideo(canvas, userId) → ExecutedResult [DEPRECATED]
        │       │   ├── switchCamera(cameraId)          → ExecutedResult
        │       │   ├── getCameraList()                 → MediaDevice[]
        │       │   ├── getActiveCamera()               → string
        │       │   ├── isSupportHDVideo()              → boolean
        │       │   ├── getVideoMaxQuality()            → VideoQuality
        │       │   ├── getMaxRenderableVideos()        → number
        │       │   ├── isSupportMultipleVideos()       → boolean
        │       │   ├── isSupportVirtualBackground()    → boolean
        │       │   ├── updateVirtualBackgroundImage(img) → ExecutedResult
        │       │   ├── mirrorVideo(enable)             → ExecutedResult
        │       │   ├── spotlightVideo(userId)          → ExecutedResult
        │       │   └── screenshotVideo(userId?)        → Promise<Blob>
        │       │
        │       ├─► Audio Functions
        │       │   ├── startAudio(options?)            → ExecutedResult
        │       │   ├── stopAudio()                     → ExecutedResult
        │       │   ├── muteAudio(userId?)              → ExecutedResult
        │       │   ├── unmuteAudio(userId?)            → ExecutedResult
        │       │   ├── muteAllAudio()                  → ExecutedResult
        │       │   ├── unmuteAllAudio()                → ExecutedResult
        │       │   ├── switchMicrophone(micId)         → ExecutedResult
        │       │   ├── switchSpeaker(speakerId)        → ExecutedResult
        │       │   ├── getMicList()                    → MediaDevice[]
        │       │   ├── getSpeakerList()                → MediaDevice[]
        │       │   ├── getActiveMicrophone()           → string
        │       │   ├── getActiveSpeaker()              → string
        │       │   ├── isAudioMuted(userId?)           → boolean
        │       │   └── enableBackgroundNoiseSuppression(enable) → ExecutedResult
        │       │
        │       ├─► Screen Share Functions
        │       │   ├── startShareScreen(canvas, options?) → ExecutedResult
        │       │   ├── stopShareScreen()               → ExecutedResult
        │       │   ├── startShareView(canvas, userId)  → ExecutedResult
        │       │   ├── stopShareView()                 → ExecutedResult
        │       │   ├── attachShareView(userId, el?)    → VideoPlayer
        │       │   ├── detachShareView(userId, el?)    → VideoPlayer
        │       │   ├── pauseShareScreen()              → ExecutedResult
        │       │   ├── resumeShareScreen()             → ExecutedResult
        │       │   ├── isStartShareScreenWithVideoElement() → boolean
        │       │   ├── getActiveShareUserId()          → number
        │       │   ├── getShareStatus()                → ShareStatus
        │       │   ├── getShareUserList()              → Participant[]
        │       │   ├── lockShare(isLocked)             → ExecutedResult
        │       │   └── setSharePrivilege(privilege)    → ExecutedResult
        │       │
        │       ├─► Annotation Functions
        │       │   ├── startAnnotation(...)            → ExecutedResult
        │       │   ├── stopAnnotation()                → ExecutedResult
        │       │   ├── getAnnotationController()       → AnnotationController
        │       │   └── canDoAnnotation()               → boolean
        │       │
        │       ├─► Processor Functions (Custom Effects)
        │       │   ├── createProcessor(params)         → Processor
        │       │   ├── addProcessor(processor)         → Promise<"">
        │       │   ├── removeProcessor(processor)      → Promise<"">
        │       │   ├── isSupportVideoProcessor()       → boolean
        │       │   ├── isSupportAudioProcessor()       → boolean
        │       │   └── isSupportShareProcessor()       → boolean
        │       │
        │       ├─► Camera Control (PTZ)
        │       │   ├── controlCamera(option)           → ExecutedResult
        │       │   ├── requestFarEndCameraControl(userId) → ExecutedResult
        │       │   ├── approveFarEndCameraControl(userId) → ExecutedResult
        │       │   └── declineFarEndCameraControl(userId) → ExecutedResult
        │       │
        │       └─► Phone Functions
        │           ├── inviteByPhone(country, phone, name) → ExecutedResult
        │           ├── cancelInviteByPhone(...)        → ExecutedResult
        │           ├── hangup()                        → ExecutedResult
        │           └── isSupportPhoneFeature()         → boolean
        │
        ├─► Level 2: Feature Clients
        │   │
        │   ├── getChatClient()           → ChatClient
        │   │   ├── send(message)                 → ExecutedResult
        │   │   ├── sendToUser(userId, message)   → ExecutedResult
        │   │   ├── sendFile(file, receiverId)    → ExecutedResult
        │   │   └── downloadFile(fileUrl, ...)    → ExecutedResult
        │   │
        │   ├── getCommandClient()        → CommandChannel
        │   │   ├── send(text)                    → ExecutedResult
        │   │   └── sendToUser(userId, text)      → ExecutedResult
        │   │
        │   ├── getRecordingClient()      → RecordingClient
        │   │   ├── startCloudRecording()         → ExecutedResult
        │   │   ├── stopCloudRecording()          → ExecutedResult
        │   │   ├── pauseCloudRecording()         → ExecutedResult
        │   │   └── resumeCloudRecording()        → ExecutedResult
        │   │
        │   ├── getLiveTranscriptionClient() → LiveTranscriptionClient
        │   │   ├── startLiveTranscription()      → ExecutedResult
        │   │   ├── stopLiveTranscription()       → ExecutedResult
        │   │   ├── enableReceivingCaption(enable) → ExecutedResult
        │   │   └── setSpokenLanguage(language)   → ExecutedResult
        │   │
        │   ├── getLiveStreamClient()     → LiveStreamClient
        │   │   ├── startLiveStream(url, key)     → ExecutedResult
        │   │   └── stopLiveStream()              → ExecutedResult
        │   │
        │   ├── getSubsessionClient()     → SubsessionClient
        │   │   ├── createSubsessions(names)      → ExecutedResult
        │   │   ├── openSubsessions(rooms)        → ExecutedResult
        │   │   ├── closeAllSubsessions()         → ExecutedResult
        │   │   ├── broadcast(message)            → ExecutedResult
        │   │   └── getSubsessionList()           → Subsession[]
        │   │
        │   ├── getWhiteboardClient()     → WhiteboardClient
        │   │   ├── startWhiteboard(options?)     → ExecutedResult
        │   │   └── stopWhiteboard()              → ExecutedResult
        │   │
        │   ├── getBroadcastStreamingClient() → BroadcastStreamingClient
        │   │   ├── startBroadcast()              → ExecutedResult
        │   │   └── stopBroadcast()               → ExecutedResult
        │   │
        │   ├── getRealTimeMediaStreamsClient() → RealTimeMediaStreamsClient
        │   │   ├── startRealTimeMediaStream()    → ExecutedResult
        │   │   └── stopRealTimeMediaStream()     → ExecutedResult
        │   │
        │   └── getLoggerClient(options?) → LoggerClient
        │       ├── log(...)                      → void
        │       └── setLogLevel(level)            → void
        │
        └─► Level 3: Participant Object (returned by getAllUser(), getUser(), getCurrentUserInfo())
            │
            └── Participant Interface
                ├── userId                    → number
                ├── displayName               → string
                ├── bVideoOn                  → boolean
                ├── muted                     → boolean
                ├── audio                     → '' | 'computer' | 'phone'
                ├── sharerOn                  → boolean
                ├── bShareAudioOn             → boolean
                └── isHost                    → boolean
```
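
Level 3 objects are plain data, so they map easily to UI state. A minimal sketch, assuming an empty `audio` value means the participant has not joined audio; `describeRoster` and its output fields are hypothetical names.

```javascript
// Hypothetical helper: turns Participant objects into display-friendly rows.
function describeRoster(client) {
  const myId = client.getCurrentUserInfo().userId;

  return client.getAllUser().map((user) => {
    // Assumption: an empty `audio` value means audio has not been joined.
    let mic = 'not joined';
    if (user.audio) {
      mic = user.muted ? 'muted' : 'live';
    }

    return {
      label: user.userId === myId ? `${user.displayName} (me)` : user.displayName,
      camera: user.bVideoOn ? 'on' : 'off',
      mic,
      sharing: Boolean(user.sharerOn),
    };
  });
}
```

The result is a snapshot, so recompute it when participant events such as `user-updated` fire.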

---

## Key Differences from the Windows SDK

| Aspect | Windows SDK | Web SDK |
|--------|-------------|---------|
| **Root Object** | `IZoomVideoSDK` | `ZoomVideo.createClient()` → `VideoClient` |
| **Feature Access** | Helpers (`getVideoHelper()`) | Stream + Clients (`getMediaStream()`, `getChatClient()`) |
| **Video Rendering** | Canvas API / Raw Data Pipe | `attachVideo()` returns `VideoPlayer` |
| **Events** | Delegate callbacks | `client.on('event', handler)` |
| **Depth** | 5 levels max | 4 levels max |
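
When porting delegate-style code, one option is a thin adapter over `client.on()`. A minimal sketch: the delegate method names and `registerDelegate` are hypothetical (they are not Windows SDK names), while the event names are Web SDK events.

```javascript
// Hypothetical delegate method names mapped to Web SDK event names.
const DELEGATE_TO_EVENT = {
  onUsersJoined: 'user-added',
  onUsersLeft: 'user-removed',
  onPeerVideoChanged: 'peer-video-state-change',
};

// Hypothetical helper: subscribes only the methods the delegate implements.
function registerDelegate(client, delegate) {
  for (const [method, event] of Object.entries(DELEGATE_TO_EVENT)) {
    if (typeof delegate[method] === 'function') {
      // Calling through `delegate` keeps `this` bound to the delegate object.
      client.on(event, (payload) => delegate[method](payload));
    }
  }
}
```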

---

## When to Use Each Level

| Level | When | Example |
|-------|------|---------|
| **Level 0** | Before SDK init, check compatibility | `ZoomVideo.checkSystemRequirements()` |
| **Level 1** | Session lifecycle, get clients | `client.join(...)`, `client.getChatClient()` |
| **Level 2** | Media operations (Stream) | `stream.startVideo()`, `stream.attachVideo()` |
| **Level 2** | Feature-specific operations (Clients) | `chatClient.send(...)`, `recordingClient.start...()` |
| **Level 3** | Participant info | `user.bVideoOn`, `user.displayName` |
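
The levels are usually visited in order. A minimal sketch, assuming the compatibility result exposes `audio` and `video` booleans and that `'en-US'` and `'Global'` suit your `init()` call; `walkLevels` is a hypothetical name, and `ZoomVideo` is the SDK's default export passed in as an argument.

```javascript
// Hypothetical helper that touches each level once, top to bottom.
async function walkLevels(ZoomVideo, { topic, token, userName, password }) {
  // Level 0: check the browser first (assumes `audio` and `video` boolean fields).
  const compatibility = ZoomVideo.checkSystemRequirements();
  if (!compatibility.audio || !compatibility.video) {
    throw new Error('Browser does not meet audio/video requirements');
  }

  // Level 1: session lifecycle (language and asset values are assumptions).
  const client = ZoomVideo.createClient();
  await client.init('en-US', 'Global');
  await client.join(topic, token, userName, password);

  // Level 2: media operations, fetched only after join() resolves.
  const stream = client.getMediaStream();
  await stream.startVideo();

  // Level 3: read participant data.
  const me = client.getCurrentUserInfo();
  return { client, stream, displayName: me.displayName };
}
```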

---

## Navigation by Feature

| Feature | Navigation Path |
|---------|-----------------|
| **Start camera** | `client.getMediaStream().startVideo()` |
| **Stop camera** | `client.getMediaStream().stopVideo()` |
| **Attach video** | `client.getMediaStream().attachVideo(userId, quality)` |
| **Detach video** | `client.getMediaStream().detachVideo(userId)` |
| **Switch camera** | `client.getMediaStream().switchCamera(deviceId)` |
| **Start audio** | `client.getMediaStream().startAudio()` |
| **Mute audio** | `client.getMediaStream().muteAudio()` |
| **Unmute audio** | `client.getMediaStream().unmuteAudio()` |
| **Start share** | `client.getMediaStream().startShareScreen(canvasOrVideo)` |
| **Stop share** | `client.getMediaStream().stopShareScreen()` |
| **View share** | `client.getMediaStream().startShareView(canvas, userId)` |
| **Send chat** | `client.getChatClient().send(message)` |
| **Start recording** | `client.getRecordingClient().startCloudRecording()` |
| **Start transcription** | `client.getLiveTranscriptionClient().startLiveTranscription()` |
| **Send command** | `client.getCommandClient().send(text)` |
| **Get participants** | `client.getAllUser()` |
| **Get myself** | `client.getCurrentUserInfo()` |
| **Leave session** | `client.leave()` |
| **End session** | `client.leave(true)` |
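
Several rows come in pairs (mute/unmute, start/stop, leave/end), which typically sit behind one button. A minimal sketch, assuming only the host should end the session for everyone; the three helper names are hypothetical.

```javascript
// Hypothetical helper: flips the local microphone state.
async function toggleMute(client) {
  const stream = client.getMediaStream();
  if (stream.isAudioMuted()) {
    await stream.unmuteAudio();
  } else {
    await stream.muteAudio();
  }
}

// Hypothetical helper: flips the local camera using the Participant flag.
async function toggleCamera(client) {
  const stream = client.getMediaStream();
  if (client.getCurrentUserInfo().bVideoOn) {
    await stream.stopVideo();
  } else {
    await stream.startVideo();
  }
}

// Hypothetical helper. Assumption: non-hosts always leave without ending the session.
async function exitSession(client, endForAll = false) {
  await client.leave(endForAll && client.isHost());
}
```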

---

## Event Subscription Pattern

Subscribe to every event through `client.on()`, including media events for features you control through `stream`:

```javascript
// Session events
client.on('connection-change', (payload) => { ... });
client.on('user-added', (payload) => { ... });
client.on('user-removed', (payload) => { ... });
client.on('user-updated', (payload) => { ... });

// Video events
client.on('peer-video-state-change', (payload) => { ... });
client.on('video-active-change', (payload) => { ... });
client.on('video-capturing-change', (payload) => { ... });

// Audio events
client.on('current-audio-change', (payload) => { ... });
client.on('active-speaker', (payload) => { ... });
client.on('host-ask-unmute-audio', (payload) => { ... });

// Share events
client.on('active-share-change', (payload) => { ... });
client.on('peer-share-state-change', (payload) => { ... });
client.on('passively-stop-share', (payload) => { ... });

// Chat events
client.on('chat-on-message', (payload) => { ... });

// Recording events
client.on('recording-change', (payload) => { ... });

// Transcription events
client.on('caption-message', (payload) => { ... });
```
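
Handlers are removed with `client.off(event, callback)`. A minimal sketch of a one-shot listener, assuming `off()` matches handlers by reference; `waitForEvent` is a hypothetical helper, not an SDK method.

```javascript
// Hypothetical helper: resolves with the first payload that matches `predicate`.
function waitForEvent(client, event, predicate = () => true) {
  return new Promise((resolve) => {
    const handler = (payload) => {
      if (!predicate(payload)) return;
      // Assumption: off() needs the same function reference that on() received.
      client.off(event, handler);
      resolve(payload);
    };
    client.on(event, handler);
  });
}
```

For example, `await waitForEvent(client, 'peer-video-state-change', (p) => p.action === 'Start')` waits for the next peer to start video. The sketch has no timeout, so it waits indefinitely if the event never fires.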

---

## Critical Timing Rules

### 1. Stream is ONLY Available After Join

```javascript
// WRONG - stream is undefined
const stream = client.getMediaStream();
await client.join(...);

// CORRECT - get stream after join
await client.join(...);
const stream = client.getMediaStream();
```
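
One way to enforce this rule is to hide the stream behind a guard that fails loudly when used too early. A minimal sketch; `createSessionHandle` is a hypothetical wrapper.

```javascript
// Hypothetical wrapper: exposes the stream only after join().
function createSessionHandle(client) {
  let stream = null;

  return {
    async join(topic, token, userName, password) {
      await client.join(topic, token, userName, password);
      stream = client.getMediaStream(); // fetched only after join() resolves
    },
    get stream() {
      if (!stream) throw new Error('Join the session before using the stream');
      return stream;
    },
    async leave(end = false) {
      await client.leave(end);
    },
  };
}
```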

### 2. Event-Driven Video Rendering

```javascript
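import { VideoQuality } from '@zoom/videosdk';

// Listen for video changes; `container` is your <video-player-container> element
client.on('peer-video-state-change', async (payload) => {
  const { action, userId } = payload;

  if (action === 'Start') {
    const element = await stream.attachVideo(userId, VideoQuality.Video_360P);
    container.appendChild(element);
  } else {
    // detachVideo() returns one element or an array; remove them from the DOM
    const detached = await stream.detachVideo(userId);
    [].concat(detached).forEach((element) => element.remove());
  }
});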
```

### 3. Check Feature Support Before Using

```javascript
// HD Video
if (stream.isSupportHDVideo()) {
  await stream.startVideo({ hd: true });
}

// Virtual Background
if (stream.isSupportVirtualBackground()) {
  await stream.updateVirtualBackgroundImage('blur');
}

// Video Processor (define `params`, your processor configuration, before this point)
if (stream.isSupportVideoProcessor()) {
  const processor = await stream.createProcessor(params);
  await stream.addProcessor(processor);
}
```
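
The same checks can be read once and used to disable unsupported UI controls. A minimal sketch, assuming each control is an element with a `disabled` property; both helper names and the capability keys are hypothetical.

```javascript
// Hypothetical helper: collects the support checks into one object.
function readCapabilities(stream) {
  return {
    hdVideo: stream.isSupportHDVideo(),
    virtualBackground: stream.isSupportVirtualBackground(),
    videoProcessor: stream.isSupportVideoProcessor(),
  };
}

// Hypothetical helper: `controls` maps a capability key to a button or input.
function disableUnsupported(capabilities, controls) {
  for (const [name, control] of Object.entries(controls)) {
    control.disabled = !capabilities[name];
  }
}
```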

---

## Practical Rules

### 1. Get Stream After Join

```javascript
// WRONG
const stream = client.getMediaStream();  // undefined!
await client.join(...);

// CORRECT
await client.join(...);
const stream = client.getMediaStream();  // Works!
```

### 2. Check Element Type for Screen Share

```javascript
// Check which element to use
if (stream.isStartShareScreenWithVideoElement()) {
  // Use HTMLVideoElement
  await stream.startShareScreen(videoElement);
} else {
  // Use HTMLCanvasElement
  await stream.startShareScreen(canvasElement);
}
```

### 3. Render Existing Participants on Mid-Session Join

```javascript
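import { VideoQuality } from '@zoom/videosdk';

// After joining, render participants whose video was already on
// (`container` is your <video-player-container> element)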
const users = client.getAllUser();
const currentUserId = client.getCurrentUserInfo().userId;

for (const user of users) {
  if (user.bVideoOn && user.userId !== currentUserId) {
    const element = await stream.attachVideo(user.userId, VideoQuality.Video_360P);
    container.appendChild(element);
  }
}
```
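
This loop and the `peer-video-state-change` handler can both try to attach the same user. A minimal sketch that combines them and skips duplicates; `renderRemoteVideos` is a hypothetical helper, and `quality` is a `VideoQuality` value passed in by the caller.

```javascript
// Hypothetical helper: renders current peers, then keeps them in sync via events.
async function renderRemoteVideos(client, stream, container, quality) {
  const attached = new Set(); // userIds attached or currently attaching

  async function attach(userId) {
    if (attached.has(userId)) return;
    attached.add(userId); // mark before awaiting so a second call is skipped
    try {
      container.appendChild(await stream.attachVideo(userId, quality));
    } catch (error) {
      attached.delete(userId); // allow a later retry
      throw error;
    }
  }

  async function detach(userId) {
    if (!attached.delete(userId)) return;
    const detached = await stream.detachVideo(userId);
    [].concat(detached).forEach((element) => element.remove());
  }

  // Subscribe first so changes during the initial loop are not missed.
  client.on('peer-video-state-change', ({ action, userId }) => {
    const task = action === 'Start' ? attach(userId) : detach(userId);
    task.catch(console.error);
  });

  const myId = client.getCurrentUserInfo().userId;
  for (const user of client.getAllUser()) {
    if (user.bVideoOn && user.userId !== myId) {
      await attach(user.userId);
    }
  }
}
```

The sketch does not serialize a stop event that arrives while an attach is still pending; a per-user queue would close that gap.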

---

## Related Documentation

- [SDK Architecture Pattern](sdk-architecture-pattern.md) - Universal 5-step pattern
- [API Reference](../references/web-reference.md) - Complete method signatures
- [SKILL.md](../SKILL.md) - Main skill overview

---

**TL;DR**: Start at `ZoomVideo.createClient()`, get the stream AFTER `join()`, use `stream.` methods for media and `client.getXXXClient()` for features, and subscribe to events via `client.on()`.
