# Chat

This guide covers chat in the Zoom Video SDK for Web: sending and receiving messages, chat history, host-controlled privileges, and file transfer.

## Getting the Chat Client

```javascript
// Get chat client after joining session
const chatClient = client.getChatClient();
```

## Sending Messages

### Send to Everyone

```javascript
// Send to all participants
await chatClient.sendToAll('Hello everyone!');
```

### Send to Specific User

```javascript
// Send private message to specific user
const userId = 12345;
await chatClient.send('Hello!', userId);
```

### Get Available Receivers

```javascript
// Get list of users you can send messages to
const receivers = chatClient.getReceivers();
receivers.forEach(user => {
  console.log(user.displayName, user.userId);
});
```
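
A stored `userId` can go stale when a participant leaves, so it may help to check it against `getReceivers()` before sending. A minimal sketch, assuming a hypothetical `sendChat` helper (not part of the SDK) where `null` means "everyone":

```javascript
// Hypothetical helper: route a message to everyone or to one reachable user
async function sendChat(chatClient, text, receiverId = null) {
  if (receiverId === null) {
    return chatClient.sendToAll(text);
  }

  // Only send privately if the user is still in the receivers list
  const isReachable = chatClient
    .getReceivers()
    .some((user) => user.userId === receiverId);

  if (!isReachable) {
    throw new Error(`User ${receiverId} is not an available receiver`);
  }

  return chatClient.send(text, receiverId);
}
```

The helper rejects instead of falling back to `sendToAll()`, so a message meant for one person is never posted publicly by accident.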

## Receiving Messages

```javascript
// Listen for incoming messages
client.on('chat-on-message', (payload) => {
  const {
    id,          // Message ID
    message,     // Message text
    sender,      // { userId, name, avatar }
    receiver,    // { userId, name } or 'everyone'
    timestamp,   // Unix timestamp in milliseconds
    isPrivate,   // Boolean - is this a private message
  } = payload;

  console.log(`[${sender.name}]: ${message}`);
  
  if (isPrivate) {
    console.log('(Private message)');
  }
  
  addMessageToUI(payload);
});
```
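
`addMessageToUI` is left to your application. One possible version, assuming the payload fields listed in the handler and a hypothetical `<ul id="chat-messages">` element (`formatMessage` is also hypothetical):

```javascript
// Hypothetical helper: build the display text for one message
function formatMessage({ message, sender, isPrivate }) {
  const badge = isPrivate ? ' (private)' : '';
  return `${sender.name}${badge}: ${message}`;
}

// Assumes a list element with the hypothetical id "chat-messages"
function addMessageToUI(payload) {
  const item = document.createElement('li');

  // textContent shows the text literally, so markup in a message is not parsed
  item.textContent = formatMessage(payload);
  item.className = payload.isPrivate ? 'message private' : 'message';

  document.getElementById('chat-messages').appendChild(item);
}
```

Message text and display names come from other participants, so `textContent` is a safer choice here than `innerHTML`.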

## Chat History

```javascript
// Get chat history for current session
const history = chatClient.getHistory();

history.forEach(msg => {
  console.log(`${msg.sender.name}: ${msg.message}`);
});
```
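
If you load history while also collecting messages from `chat-on-message`, the same message could end up in both lists. A minimal sketch of a merge, assuming every message has a unique `id` and a numeric `timestamp` (`mergeMessages` is a hypothetical name):

```javascript
// Hypothetical helper: combine history and live messages without duplicates
function mergeMessages(history, live) {
  const byId = new Map();

  // Later entries overwrite earlier ones, so the live copy of a message wins
  for (const msg of [...history, ...live]) {
    byId.set(msg.id, msg);
  }

  // Oldest message first
  return [...byId.values()].sort((a, b) => a.timestamp - b.timestamp);
}
```

Call it as `mergeMessages(chatClient.getHistory(), liveMessages)`, where `liveMessages` is your own array of received payloads.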

## Chat Privileges

### Check Current Privilege

```javascript
import { ChatPrivilege } from '@zoom/videosdk';

const privilege = chatClient.getPrivilege();

switch (privilege) {
  case ChatPrivilege.All:
    // Can chat to everyone and privately
    break;
  case ChatPrivilege.NoOne:
    // Cannot send chat
    break;
  case ChatPrivilege.EveryonePublicly:
    // Can only send to everyone (no private)
    break;
}
```
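
The three privileges reduce to two questions for the UI: can the user send at all, and can they send privately? A minimal sketch, using a hypothetical `getChatPermissions` helper:

```javascript
import { ChatPrivilege } from '@zoom/videosdk';

// Hypothetical helper: map a privilege to the actions the UI should allow
function getChatPermissions(privilege) {
  const canSendPrivately = privilege === ChatPrivilege.All;
  const canSend = canSendPrivately || privilege === ChatPrivilege.EveryonePublicly;

  return { canSend, canSendPrivately };
}
```

Any value the helper does not recognize disables both actions, which is the conservative default.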

### Set Privilege (Host Only)

```javascript
import { ChatPrivilege } from '@zoom/videosdk';

// Only the host can change chat privileges
await chatClient.setPrivilege(ChatPrivilege.All);           // Allow all chat
await chatClient.setPrivilege(ChatPrivilege.NoOne);         // Disable chat
await chatClient.setPrivilege(ChatPrivilege.EveryonePublicly); // Public only
```

### Listen for Privilege Changes

```javascript
import { ChatPrivilege } from '@zoom/videosdk';

client.on('chat-privilege-change', (payload) => {
  const { chatPrivilege } = payload;
  
  if (chatPrivilege === ChatPrivilege.NoOne) {
    disableChatInput();
    showNotification('Chat has been disabled by host');
  } else {
    enableChatInput();
  }
});
```

## File Transfer

### Check if File Transfer is Enabled

```javascript
const isEnabled = chatClient.isFileTransferEnabled();

if (isEnabled) {
  // Get file transfer settings
  const settings = chatClient.getFileTransferSetting();
  console.log('Max file size:', settings.maxFileSize);
}
```

### Send File

```javascript
// Track upload progress (register before sending so no events are missed)
client.on('chat-file-upload-progress', (payload) => {
  const { fileName, progress, status, fileSize } = payload;
  
  console.log(`Upload ${fileName}: ${progress}%`);
  
  if (status === 'success') {
    console.log('Upload complete');
  } else if (status === 'fail') {
    console.log('Upload failed');
  }
});

// Send a file to a specific user
const file = document.getElementById('fileInput').files[0];
const userId = 12345;

// files[0] is undefined until the user picks a file
if (file) {
  try {
    const cancelFn = await chatClient.sendFile(file, userId);

    // To cancel the upload
    // cancelFn();
  } catch (error) {
    console.error('File upload failed:', error);
  }
}
```
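
To show a progress bar and a cancel button per file, the cancel function has to be kept alongside the progress events. A minimal sketch, assuming a hypothetical `createUploadTracker` helper, unique file names among active uploads, a `sendFile()` that resolves before the upload finishes, and the `'success'` / `'fail'` status values used in the progress handler (check these against your SDK version):

```javascript
// Hypothetical helper: track active uploads by file name
function createUploadTracker() {
  const uploads = new Map(); // fileName -> { progress, cancelFn }

  return {
    // Call with the cancel function that sendFile() resolves to
    add(fileName, cancelFn) {
      uploads.set(fileName, { progress: 0, cancelFn });
    },

    // Call from the 'chat-file-upload-progress' handler
    update({ fileName, progress, status }) {
      const upload = uploads.get(fileName);
      if (!upload) return;

      // Assumed status values: finished uploads can no longer be cancelled
      if (status === 'success' || status === 'fail') {
        uploads.delete(fileName);
      } else {
        upload.progress = progress;
      }
    },

    // Returns true if an active upload was cancelled
    cancel(fileName) {
      const upload = uploads.get(fileName);
      if (!upload) return false;

      upload.cancelFn();
      uploads.delete(fileName);
      return true;
    },

    // Returns undefined when the file is not being uploaded
    getProgress(fileName) {
      return uploads.get(fileName)?.progress;
    },
  };
}
```

Wire it up with `client.on('chat-file-upload-progress', tracker.update)` and `tracker.add(file.name, await chatClient.sendFile(file, userId))`.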

### Download File

```javascript
// Download file from message
const messageId = 'msg123';
const fileUrl = 'https://...';

try {
  const cancelFn = await chatClient.downloadFile(messageId, fileUrl);
  
  // Or get as blob for display
  const blob = await chatClient.downloadFile(messageId, fileUrl, true);
  const url = URL.createObjectURL(blob);
  // Display image or create download link
} catch (error) {
  console.error('Download failed:', error);
}

// Track download progress
client.on('chat-file-download-progress', (payload) => {
  const { fileName, progress, status, fileBlob } = payload;
  
  console.log(`Download ${fileName}: ${progress}%`);
  
  if (status === 'success' && fileBlob) {
    // File ready
    const url = URL.createObjectURL(fileBlob);
  }
});
```
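
Each `URL.createObjectURL()` call keeps its blob in memory until the URL is revoked or the page unloads. A minimal sketch for reusing and releasing those URLs, assuming a hypothetical `createObjectUrlCache` helper keyed by message ID (the `urlApi` parameter is only there so the global `URL` can be swapped out in tests):

```javascript
// Hypothetical helper: one object URL per message, released together
function createObjectUrlCache(urlApi = URL) {
  const urls = new Map(); // messageId -> object URL

  return {
    // Reuse the existing URL so re-rendering does not create duplicates
    get(messageId, blob) {
      if (!urls.has(messageId)) {
        urls.set(messageId, urlApi.createObjectURL(blob));
      }
      return urls.get(messageId);
    },

    // Revoke every URL so the browser can free the blobs
    releaseAll() {
      for (const url of urls.values()) {
        urlApi.revokeObjectURL(url);
      }
      urls.clear();
    },
  };
}
```

Call `releaseAll()` when the chat panel closes or the user leaves the session.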

## Complete Chat Component

```javascript
import { ChatPrivilege } from '@zoom/videosdk';

class ChatManager {
  constructor(client) {
    this.client = client;
    this.chatClient = null;
    this.messages = [];
  }

  init() {
    this.chatClient = this.client.getChatClient();
    this.setupEventListeners();
    this.loadHistory();
  }

  setupEventListeners() {
    // Incoming messages
    this.client.on('chat-on-message', (payload) => {
      this.messages.push(payload);
      this.onMessageReceived(payload);
    });

    // Privilege changes
    this.client.on('chat-privilege-change', (payload) => {
      this.onPrivilegeChange(payload.chatPrivilege);
    });

    // File upload progress
    this.client.on('chat-file-upload-progress', (payload) => {
      this.onUploadProgress(payload);
    });

    // File download progress
    this.client.on('chat-file-download-progress', (payload) => {
      this.onDownloadProgress(payload);
    });
  }

  loadHistory() {
    this.messages = this.chatClient.getHistory();
    this.renderMessages();
  }

  async sendMessage(text, receiverId = null) {
    const privilege = this.chatClient.getPrivilege();
    
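    if (privilege === ChatPrivilege.NoOne) {
      throw new Error('Chat is disabled');
    }

    if (receiverId && privilege === ChatPrivilege.EveryonePublicly) {
      throw new Error('Private chat is disabled');
    }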

    try {
      if (receiverId) {
        await this.chatClient.send(text, receiverId);
      } else {
        await this.chatClient.sendToAll(text);
      }
    } catch (error) {
      console.error('Failed to send message:', error);
      throw error;
    }
  }

  async sendFile(file, receiverId) {
    if (!this.chatClient.isFileTransferEnabled()) {
      throw new Error('File transfer is disabled');
    }

    const settings = this.chatClient.getFileTransferSetting();
    if (file.size > settings.maxFileSize) {
      throw new Error(`File too large. Max: ${settings.maxFileSize} bytes`);
    }

    return await this.chatClient.sendFile(file, receiverId);
  }

  getReceivers() {
    return this.chatClient.getReceivers();
  }

  getPrivilege() {
    return this.chatClient.getPrivilege();
  }

  // Override these in your implementation
  onMessageReceived(message) {
    console.log('New message:', message);
    this.renderMessages();
  }

  onPrivilegeChange(privilege) {
    console.log('Privilege changed:', privilege);
  }

  onUploadProgress(progress) {
    console.log('Upload:', progress);
  }

  onDownloadProgress(progress) {
    console.log('Download:', progress);
  }

  renderMessages() {
    // Implement your UI rendering
  }
}

// Usage
const chatManager = new ChatManager(client);
chatManager.init();

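// Send message
document.getElementById('send-btn').onclick = async () => {
  const input = document.getElementById('chat-input');
  if (!input.value.trim()) return;

  try {
    await chatManager.sendMessage(input.value);
    input.value = '';
  } catch (error) {
    // Keep the text in the input so the user can retry
    console.error(error);
  }
};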
```
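
`ChatManager` registers anonymous listeners, so it has no references to pass to `client.off()` later. One way to add cleanup, sketched with a hypothetical `subscribe` helper that assumes `off()` takes the same event name and handler as `on()`:

```javascript
// Hypothetical helper: register several listeners and return one cleanup function
function subscribe(client, handlers) {
  const entries = Object.entries(handlers); // [eventName, handler] pairs

  entries.forEach(([event, handler]) => client.on(event, handler));

  // off() receives the same function references that on() did
  return () => entries.forEach(([event, handler]) => client.off(event, handler));
}
```

`setupEventListeners()` could store the result, for example `this.unsubscribe = subscribe(this.client, handlers)`, and call it when the user leaves the session so a second `init()` does not handle each message twice.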

## React Component

```typescript
import React, { useState, useEffect, useRef } from 'react';
import { VideoClient, ChatPrivilege } from '@zoom/videosdk';

interface ChatMessage {
  id: string;
  message: string;
  sender: { userId: number; name: string };
  timestamp: number;
  isPrivate: boolean;
}

interface ChatProps {
  client: typeof VideoClient;
}

export const Chat: React.FC<ChatProps> = ({ client }) => {
  const [messages, setMessages] = useState<ChatMessage[]>([]);
  const [inputValue, setInputValue] = useState('');
  const [privilege, setPrivilege] = useState<ChatPrivilege>(ChatPrivilege.All);
  const [receivers, setReceivers] = useState<any[]>([]);
  const [selectedReceiver, setSelectedReceiver] = useState<number | null>(null);
  const messagesEndRef = useRef<HTMLDivElement>(null);
  
  const chatClient = client.getChatClient();

  useEffect(() => {
    // Load history
    setMessages(chatClient.getHistory());
    setReceivers(chatClient.getReceivers());
    setPrivilege(chatClient.getPrivilege());

    // Listen for new messages
    const handleMessage = (payload: ChatMessage) => {
      setMessages(prev => [...prev, payload]);
    };

    // Listen for privilege changes
    const handlePrivilege = (payload: { chatPrivilege: ChatPrivilege }) => {
      setPrivilege(payload.chatPrivilege);
    };

    // Listen for user changes (update receivers)
    const handleUserChange = () => {
      setReceivers(chatClient.getReceivers());
    };

    client.on('chat-on-message', handleMessage);
    client.on('chat-privilege-change', handlePrivilege);
    client.on('user-added', handleUserChange);
    client.on('user-removed', handleUserChange);

    return () => {
      client.off('chat-on-message', handleMessage);
      client.off('chat-privilege-change', handlePrivilege);
      client.off('user-added', handleUserChange);
      client.off('user-removed', handleUserChange);
    };
  }, [client, chatClient]);

  // Auto-scroll to bottom
  useEffect(() => {
    messagesEndRef.current?.scrollIntoView({ behavior: 'smooth' });
  }, [messages]);

  const sendMessage = async () => {
    if (!inputValue.trim()) return;
    if (privilege === ChatPrivilege.NoOne) return;

    try {
      if (selectedReceiver) {
        await chatClient.send(inputValue, selectedReceiver);
      } else {
        await chatClient.sendToAll(inputValue);
      }
      setInputValue('');
    } catch (error) {
      console.error('Send failed:', error);
    }
  };

  const handleKeyPress = (e: React.KeyboardEvent) => {
    if (e.key === 'Enter' && !e.shiftKey) {
      e.preventDefault();
      sendMessage();
    }
  };

  const isDisabled = privilege === ChatPrivilege.NoOne;

  return (
    <div className="chat-container">
      <div className="chat-messages">
        {messages.map((msg) => (
          <div key={msg.id} className={`message ${msg.isPrivate ? 'private' : ''}`}>
            <span className="sender">{msg.sender.name}</span>
            {msg.isPrivate && <span className="private-badge">(private)</span>}
            <p className="text">{msg.message}</p>
            <span className="time">
              {new Date(msg.timestamp).toLocaleTimeString()}
            </span>
          </div>
        ))}
        <div ref={messagesEndRef} />
      </div>

      <div className="chat-input-area">
        <select
          value={selectedReceiver || ''}
          onChange={(e) => setSelectedReceiver(e.target.value ? Number(e.target.value) : null)}
          disabled={isDisabled || privilege === ChatPrivilege.EveryonePublicly}
        >
          <option value="">Everyone</option>
          {receivers.map((r) => (
            <option key={r.userId} value={r.userId}>
              {r.displayName}
            </option>
          ))}
        </select>

        <input
          type="text"
          value={inputValue}
          onChange={(e) => setInputValue(e.target.value)}
          onKeyPress={handleKeyPress}
          placeholder={isDisabled ? 'Chat disabled' : 'Type a message...'}
          disabled={isDisabled}
        />

        <button onClick={sendMessage} disabled={isDisabled || !inputValue.trim()}>
          Send
        </button>
      </div>

      {isDisabled && (
        <div className="chat-disabled-notice">
          Chat has been disabled by the host
        </div>
      )}
    </div>
  );
};
```

## Key Points

1. **Get ChatClient after joining** - Call `client.getChatClient()` only after `join()` resolves
2. **Check privileges** - The host can disable chat or limit it to public messages
3. **Handle private messages** - Check the `isPrivate` flag in the message payload
4. **Check file transfer** - Call `isFileTransferEnabled()` before sending files
5. **Update receivers list** - Refresh when participants join/leave
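
Outside React, the receivers refresh can be sketched as a small watcher. This assumes a hypothetical `watchReceivers` helper and an `onChange` callback that you supply to redraw your recipient picker:

```javascript
// Hypothetical helper: report the receivers list now and on every join or leave
function watchReceivers(client, chatClient, onChange) {
  const refresh = () => onChange(chatClient.getReceivers());

  client.on('user-added', refresh);
  client.on('user-removed', refresh);
  refresh(); // Populate the picker immediately

  // Call the returned function to stop watching
  return () => {
    client.off('user-added', refresh);
    client.off('user-removed', refresh);
  };
}
```

Re-reading `getReceivers()` on each event avoids maintaining a second participant list that could drift from the SDK's.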

## Error Handling

```javascript
try {
  await chatClient.sendToAll('Hello');
} catch (error) {
  switch (error.type) {
    case 'IMPROPER_MEETING_STATE':
      // Not in a session
      break;
    case 'INSUFFICIENT_PRIVILEGES':
      // Chat disabled or no permission
      break;
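    case 'INVALID_PARAMETERS':
      // Invalid message or receiver
      break;
    default:
      // Log anything unexpected instead of swallowing it
      console.error('Failed to send message:', error);
  }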
}
```
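
When the only action per case is telling the user what went wrong, a lookup table can replace the `switch`. A minimal sketch, assuming a hypothetical `describeChatError` helper and illustrative message wording:

```javascript
// Illustrative wording; adjust to your app's tone and locale
const CHAT_ERROR_MESSAGES = new Map([
  ['IMPROPER_MEETING_STATE', 'Join a session before sending messages.'],
  ['INSUFFICIENT_PRIVILEGES', 'You do not have permission to send this message.'],
  ['INVALID_PARAMETERS', 'Check the message text and the selected receiver.'],
]);

// Hypothetical helper: turn an error into text for the user
function describeChatError(error) {
  // Errors with a missing or unlisted type get a generic message
  return CHAT_ERROR_MESSAGES.get(error?.type) ?? 'Message could not be sent.';
}
```

In the `catch` block, pass the result to your own notification code, for example `showNotification(describeChatError(error))`.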

## Related Documentation

- [Event Handling](event-handling.md) - Chat events
- [API Reference](../references/web-reference.md) - Full ChatClient API
