# Command Channel

Complete working code for custom command messaging between participants on Web.

---

## Overview

The command channel enables custom data exchange between participants within the same session. Use cases:
- Application-specific signaling
- Session transfer / waiting room coordination
- Real-time collaboration data
- Custom control messages

```
+-------------------------------------------------------------------+
|                    COMMAND CHANNEL FLOW (Web)                     |
+-------------------------------------------------------------------+
|  Setup:                                                           |
|    client.join() -> client.getCommandClient()                     |
|                                                                   |
|  Sender:                                                          |
|    cmdClient.send(message)           [broadcast to all]           |
|    cmdClient.send(message, userId)   [targeted]                   |
|                                                                   |
|  Receiver:                                                        |
|    client.on('command-channel-message', callback)                 |
|                                                                   |
|  IMPORTANT: Command channel is SESSION-SCOPED.                    |
|  It does NOT span across different sessions.                      |
+-------------------------------------------------------------------+
```

**Key difference from native SDKs**: Web uses `getCommandClient()`, NOT the `getCmdChannel()` call used by the Linux and Windows native SDKs.

---

## Limitations

| Limit | Value |
|-------|-------|
| Max message rate | 60 messages/second |
| Max message size | ~1KB recommended |
| Reliability | Best effort (delivery not guaranteed) |
| Scope | Same session only |
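
The rate and size limits can be enforced on the sending side. This is a minimal sketch, assuming 1024 bytes stands in for "~1KB". `createThrottledSender` is a hypothetical helper, not part of the SDK.

```javascript
// Assumption: 1024 bytes approximates the "~1KB" recommendation
const MAX_BYTES = 1024;
// 17 ms between sends keeps the rate just under 60 messages/second
const GAP_MS = Math.ceil(1000 / 60);

// Hypothetical helper: queues messages and sends them one at a time
function createThrottledSender(cmdClient) {
    const queue = [];
    let draining = false;

    function drain() {
        if (queue.length === 0) {
            draining = false;
            return;
        }
        const { message, userId } = queue.shift();
        // Schedule the next step first so one failed send cannot stall the queue
        setTimeout(drain, GAP_MS);
        const result = userId === undefined
            ? cmdClient.send(message)
            : cmdClient.send(message, userId);
        // Assumption: send() may return a promise, so log rejections
        Promise.resolve(result).catch((e) => console.warn('Send failed:', e));
    }

    return function enqueue(message, userId) {
        // Measure UTF-8 bytes, not string length
        const size = new TextEncoder().encode(message).length;
        if (size > MAX_BYTES) {
            throw new RangeError(`Command too large: ${size} bytes`);
        }
        queue.push({ message, userId });
        if (!draining) {
            draining = true;
            drain();
        }
    };
}
```

Create one sender per session (`const enqueue = createThrottledSender(cmdClient)`) and route every outgoing command through it, since separate senders would each spend the full budget.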

**Note**: Commands are not persisted, so late joiners do not receive commands sent before they joined.
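
One way to bring a late joiner up to date is to have it ask for a snapshot of the current state. This is a sketch, assuming exactly one participant owns the state. The `sync-request` and `sync-state` message types, `enableStateSync`, and its three callbacks are hypothetical names.

```javascript
// Hypothetical helper: message types and callbacks are application-defined
function enableStateSync(client, cmdClient, { isStateOwner, getState, applyState }) {
    client.on('command-channel-message', (payload) => {
        let msg;
        try {
            msg = JSON.parse(payload.text);
        } catch {
            return;  // Ignore non-JSON commands
        }

        if (msg?.type === 'sync-request' && isStateOwner()) {
            // Reply only to the participant who asked
            const reply = JSON.stringify({ type: 'sync-state', data: getState() });
            cmdClient.send(reply, payload.senderId);
        } else if (msg?.type === 'sync-state') {
            applyState(msg.data);
        }
    });

    // The late joiner calls this once its channel is connected
    return function requestSync() {
        cmdClient.send(JSON.stringify({ type: 'sync-request' }));
    };
}
```

The snapshot is itself a command, so it has to fit within the recommended message size.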

---

## Setup Order (Critical)

You MUST call `getCommandClient()` and register listeners AFTER `client.join()` resolves. The command channel subsystem is not active until the client has joined a session.

```javascript
// CORRECT: Everything after join
await client.join(topic, jwt, userName);
const cmdClient = client.getCommandClient();
client.on('command-channel-status', (status) => { /* ... */ });
client.on('command-channel-message', (payload) => { /* ... */ });
```

```javascript
// WRONG: Registering before join (command channel not active yet)
await client.init('en-US', 'Global', { patchJsMedia: true });
client.on('command-channel-message', handler);  // WILL NOT RECEIVE MESSAGES
await client.join(topic, jwt, userName);
```

If you do not call `getCommandClient()` after join, the command channel may never connect, in which case `command-channel-status` never fires.
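
Because this failure is silent, it can help to turn it into a visible error. This is a minimal sketch: `activateCommandChannel` and the 10 second timeout are hypothetical, and it assumes `client.off()` removes a listener.

```javascript
// Hypothetical helper: call it right after `await client.join(...)`
function activateCommandChannel(client, timeoutMs = 10000) {
    const cmdClient = client.getCommandClient();

    return new Promise((resolve, reject) => {
        const onStatus = (status) => {
            // status is true when connected, false when disconnected
            if (status !== true) return;
            clearTimeout(timer);
            client.off('command-channel-status', onStatus);
            resolve(cmdClient);
        };

        // Fail loudly if no connected status arrives in time
        const timer = setTimeout(() => {
            client.off('command-channel-status', onStatus);
            reject(new Error('Command channel did not connect'));
        }, timeoutMs);

        client.on('command-channel-status', onStatus);
    });
}
```

With `const cmdClient = await activateCommandChannel(client)`, code after the `await` can send immediately, and a setup mistake surfaces as a rejected promise.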

---

## Complete Working Example

```javascript
import ZoomVideo from '@zoom/videosdk';

const client = ZoomVideo.createClient();

async function joinAndSetupCommandChannel(topic, jwt, userName) {
    // 1. Initialize
    await client.init('en-US', 'Global', { patchJsMedia: true });

    // 2. Join session
    await client.join(topic, jwt, userName);

    // 3. Activate command channel (MUST be after join)
    const cmdClient = client.getCommandClient();

    // 4. Listen for connection status
    client.on('command-channel-status', (status) => {
        console.log('Command channel status:', status);
        if (status === true) {
            console.log('Command channel connected - ready to send');
        }
    });

    // 5. Listen for incoming commands
    client.on('command-channel-message', (payload) => {
        try {
            const data = JSON.parse(payload.text);
            console.log('Command received:', data);
            handleCommand(data);
        } catch (e) {
            console.log('Raw command received:', payload.text);
        }
    });

    return cmdClient;
}

// Send a command (broadcast to all participants in session)
function sendCommand(cmdClient, type, data) {
    const message = JSON.stringify({ type, data });
    cmdClient.send(message);
}

// Send to a specific participant
function sendCommandToUser(cmdClient, userId, type, data) {
    const message = JSON.stringify({ type, data });
    cmdClient.send(message, userId);
}

// Handle incoming commands
function handleCommand(data) {
    switch (data.type) {
        case 'ping':
            console.log('Received ping');
            break;
        case 'transfer':
            console.log('Transfer info:', data);
            break;
        default:
            console.log('Unknown command type:', data.type);
    }
}
```
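
As the number of command types grows, the `switch` in `handleCommand` can be swapped for a lookup table that also validates the `{ type, data }` envelope. This is a sketch of that alternative; `createDispatcher` and the `pong` reply are hypothetical.

```javascript
// Hypothetical helper: maps command types to handler functions
function createDispatcher(handlers) {
    // A Map avoids matching inherited keys such as 'constructor'
    const table = new Map(Object.entries(handlers));

    // Returns true if a handler ran, false if the command was ignored
    return function dispatch(payload) {
        let msg;
        try {
            msg = JSON.parse(payload.text);
        } catch {
            return false;  // Not JSON
        }
        const handler = table.get(msg?.type);
        if (!handler) return false;  // Missing or unknown type
        handler(msg.data, payload.senderId);
        return true;
    };
}

// Hypothetical wiring: answer each ping with a targeted pong
function registerHandlers(client, cmdClient) {
    const dispatch = createDispatcher({
        ping: (data, senderId) => {
            cmdClient.send(JSON.stringify({ type: 'pong', data }), senderId);
        },
        transfer: (data) => console.log('Transfer info:', data),
    });
    client.on('command-channel-message', dispatch);
}
```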

---

## Events Reference

### command-channel-status

Fires when the command channel connection status changes.

```javascript
client.on('command-channel-status', (status) => {
    // status: boolean - true when connected, false when disconnected
    if (status) {
        // Safe to send commands now
    }
});
```
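
Since the status can also change to disconnected, a sender can hold broadcasts while the channel is down and flush them on reconnect. This is a minimal sketch; `createBufferedSender` and the cap of 50 messages are hypothetical.

```javascript
// Hypothetical helper: register it right after getCommandClient()
function createBufferedSender(client, cmdClient, maxBuffered = 50) {
    let connected = false;
    const pending = [];

    client.on('command-channel-status', (status) => {
        // status is true when connected, false when disconnected
        connected = status === true;
        // Flush held messages in the order they were queued
        while (connected && pending.length > 0) {
            cmdClient.send(pending.shift());
        }
    });

    return function send(message) {
        if (connected) {
            cmdClient.send(message);
            return;
        }
        // Drop the oldest message when the buffer is full
        if (pending.length >= maxBuffered) pending.shift();
        pending.push(message);
    };
}
```

Keeping the cap below 60 means a single flush stays within the per-second message limit.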

### command-channel-message

Fires when a command is received from another participant.

```javascript
client.on('command-channel-message', (payload) => {
    // payload.text: string - the command message content
    // payload.senderId: number - user ID of the sender
    const message = payload.text;
    console.log('Received:', message);
});
```
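
Delivery is best effort, but `payload.senderId` lets the receiver acknowledge a command so the sender can retry when no reply arrives. This is a sketch of an application-level ack/retry layer, assuming both sides run the same code. `createReliableChannel`, the `id` field, the `ack` type, and the retry defaults are hypothetical.

```javascript
// Hypothetical helper: ack/retry on top of targeted sends
function createReliableChannel(client, cmdClient, onCommand, { retryMs = 1000, maxTries = 3 } = {}) {
    const waiting = new Map();  // id -> callback to run when the ack arrives
    const seen = new Set();     // "senderId:id" keys already delivered
    let nextId = 0;

    client.on('command-channel-message', (payload) => {
        let msg;
        try {
            msg = JSON.parse(payload.text);
        } catch {
            return;  // Ignore non-JSON commands
        }
        if (msg?.type === 'ack') {
            waiting.get(msg.id)?.();
            return;
        }
        if (msg?.id === undefined) return;

        // Always ack, even duplicates: the first ack may have been lost
        cmdClient.send(JSON.stringify({ type: 'ack', id: msg.id }), payload.senderId);
        const key = `${payload.senderId}:${msg.id}`;
        if (seen.has(key)) return;
        seen.add(key);
        onCommand(msg);
    });

    // Resolves on ack, rejects after maxTries unanswered sends
    return function sendReliable(userId, type, data) {
        const id = nextId++;
        const text = JSON.stringify({ id, type, data });
        return new Promise((resolve, reject) => {
            let tries = 0;
            let timer;
            const attempt = () => {
                if (tries++ === maxTries) {
                    waiting.delete(id);
                    reject(new Error(`No ack for command ${id}`));
                    return;
                }
                timer = setTimeout(attempt, retryMs);
                cmdClient.send(text, userId);
            };
            waiting.set(id, () => {
                clearTimeout(timer);
                waiting.delete(id);
                resolve();
            });
            attempt();
        });
    };
}
```

Acks and retries count toward the message rate, and `seen` grows for the life of the session, so reserve this pattern for low-volume commands such as transfers.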

---

## Cross-Platform Compatibility

When sending commands between Web and Linux/Windows native SDKs:

| Property | Web SDK | Linux SDK | Windows SDK |
|----------|---------|-----------|-------------|
| Get channel | `getCommandClient()` | `getCmdChannel()` | `getCmdChannel()` |
| Send broadcast | `cmdClient.send(msg)` | `sendCommand(nullptr, msg)` | `sendCommand(NULL, msg)` |
| Send targeted | `cmdClient.send(msg, userId)` | `sendCommand(user, msg)` | `sendCommand(user, msg)` |
| String type | JavaScript string | `const char*` (UTF-8) | `const wchar_t*` (wide) |
| Receive event | `command-channel-message` | `onCommandReceived` callback | `onCommandReceived` callback |

Use JSON strings as the message format for cross-platform compatibility.
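
The string types differ per platform, so non-ASCII text depends on each side converting encodings correctly. One precaution is to escape it so the message contains only ASCII characters. This is a minimal sketch, assuming the native side parses with a standard JSON library; `encodeCommand` is a hypothetical helper.

```javascript
// Hypothetical helper: builds a JSON command containing only ASCII characters
function encodeCommand(type, data) {
    return JSON.stringify({ type, data }).replace(
        /[\u0080-\uffff]/g,
        // Escape each UTF-16 code unit as \uXXXX (surrogate pairs become two escapes)
        (ch) => '\\u' + ch.charCodeAt(0).toString(16).padStart(4, '0')
    );
}

console.log(encodeCommand('greet', 'café'));
// {"type":"greet","data":"caf\u00e9"}
```

Any JSON parser restores the original text. The cost is size: each escape takes 6 bytes of the ~1KB budget.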

---

## Common Issues

### Commands Not Received

**Cause**: `getCommandClient()` was not called after join, or listeners were registered before join.

**Fix**: Follow the required setup order: join first, then call `getCommandClient()`, then register listeners.

### command-channel-status Never Fires

**Cause**: `getCommandClient()` was not called after join.

**Fix**: You must explicitly call `client.getCommandClient()` after join to activate the channel.

### Cross-SDK Messages Not Arriving

**Cause**: SDK version mismatch or timing issues between platforms.

**Fix**: Add a server-side polling fallback:
```javascript
const pollTimer = setInterval(async () => {
    const res = await fetch(`/api/status/${sessionName}`);
    const data = await res.json();
    if (data.ready) {
        clearInterval(pollTimer);
        handleData(data);
    }
}, 3000);
```
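
With a fallback in place, the same data can arrive over both the command channel and the poll. This sketch takes whichever comes first and stops the other. `waitForReady`, `fetchStatus`, and the `ready` message type are hypothetical, and it assumes `client.off()` removes a listener.

```javascript
// Hypothetical helper: fetchStatus() resolves to the server's status object
function waitForReady(client, fetchStatus, intervalMs = 3000) {
    return new Promise((resolve) => {
        // Stop both sources; a promise settles only once, so late results are ignored
        const finish = (data) => {
            clearInterval(pollTimer);
            client.off('command-channel-message', onMessage);
            resolve(data);
        };

        const onMessage = (payload) => {
            let msg;
            try {
                msg = JSON.parse(payload.text);
            } catch {
                return;  // Ignore non-JSON commands
            }
            if (msg?.type === 'ready') finish(msg.data);
        };

        const pollTimer = setInterval(async () => {
            try {
                const data = await fetchStatus();
                if (data.ready) finish(data);
            } catch (e) {
                console.warn('Status poll failed:', e);
            }
        }, intervalMs);

        client.on('command-channel-message', onMessage);
    });
}
```

Calling `handleData(await waitForReady(client, fetchStatus))` then runs the handler exactly once.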

---

## Related Documentation

- [Session Join Pattern](session-join-pattern.md) - Session setup
- [Event Handling](event-handling.md) - Event listener patterns
- [Linux Command Channel](../../linux/examples/command-channel.md) - Linux native equivalent
- [Windows Command Channel](../../windows/examples/command-channel.md) - Windows native equivalent
- [Authorization](../../references/authorization.md) - JWT roleType for host/co-host
