# Event Handling

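A guide to handling events in the Zoom Video SDK for Web. The snippets assume an initialized `client` and its media `stream` (see [Session Join](session-join-pattern.md)). UI helpers such as `showReconnectingUI()` or `updateMuteUI()` are placeholders for your own application code, not SDK functions.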

## Event Registration Pattern

```javascript
// Register event listener
client.on('event-name', (payload) => {
  // Handle event
});

// Remove event listener
client.off('event-name', handlerFunction);
```
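
One way to avoid losing the handler reference is to return an unsubscribe function at registration time. This is a minimal sketch: `subscribe` is a hypothetical helper, and `createStubClient` is a hypothetical stand-in for the SDK client whose `emit` method exists only to make the example runnable.

```javascript
// Hypothetical helper: registers a handler and returns a function that removes it
function subscribe(client, event, handler) {
  client.on(event, handler);
  // The closure keeps the exact reference that off() needs
  return () => client.off(event, handler);
}

// Hypothetical stand-in for the SDK client (emit() is not an SDK method)
function createStubClient() {
  const listeners = new Map();
  return {
    on(event, handler) {
      if (!listeners.has(event)) listeners.set(event, new Set());
      listeners.get(event).add(handler);
    },
    off(event, handler) {
      listeners.get(event)?.delete(handler);
    },
    emit(event, payload) {
      listeners.get(event)?.forEach((handler) => handler(payload));
    },
  };
}

const stubClient = createStubClient();
const states = [];
const unsubscribe = subscribe(stubClient, 'connection-change', (payload) => {
  states.push(payload.state);
});

stubClient.emit('connection-change', { state: 'Connected' });
unsubscribe();
stubClient.emit('connection-change', { state: 'Closed' }); // No listener left
console.log(states); // [ 'Connected' ]
```

With this shape, inline arrow functions can still be removed, because the caller only needs to keep the returned function.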

## Critical Events (Must Handle)

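Every Video SDK application should handle these events: they keep the connection status, participant list, video, audio, and screen share views in sync with the session.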

### Connection Events

```javascript
// Connection state changes - REQUIRED
client.on('connection-change', (payload) => {
  const { state, reason } = payload;
  
  switch (state) {
    case 'Connected':
      console.log('Successfully connected to session');
      hideReconnectingUI(); // App-defined helper: clear any reconnecting notice
      break;
    case 'Reconnecting':
      console.log('Connection lost, attempting to reconnect...', reason);
      showReconnectingUI();
      break;
    case 'Closed':
      console.log('Disconnected from session', reason);
      handleDisconnect(reason);
      break;
    case 'Fail':
      console.error('Connection failed', reason);
      break;
  }
});

function handleDisconnect(reason) {
  // Reasons: 'ended by host', 'kicked by host', 'session ended', etc.
  cleanup();
  showDisconnectMessage(reason);
}
```
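
The four states can also be mapped to a single view model, so each event fully describes what the UI should show. This is a sketch under stated assumptions: `describeConnection` and its fields (`banner`, `controlsEnabled`, `sessionOver`) are hypothetical, and treating `Fail` as terminal is an application choice.

```javascript
// Hypothetical mapping from a connection-change payload to UI state
function describeConnection({ state, reason }) {
  const suffix = reason ? `: ${reason}` : '';

  switch (state) {
    case 'Connected':
      return { banner: null, controlsEnabled: true, sessionOver: false };
    case 'Reconnecting':
      return { banner: 'Reconnecting...', controlsEnabled: false, sessionOver: false };
    case 'Closed':
      return { banner: `Disconnected${suffix}`, controlsEnabled: false, sessionOver: true };
    case 'Fail':
      // Assumption: the app treats a failed connection as the end of the session
      return { banner: `Connection failed${suffix}`, controlsEnabled: false, sessionOver: true };
    default:
      // Unknown state: the caller keeps the current UI
      return null;
  }
}

const view = describeConnection({ state: 'Closed', reason: 'ended by host' });
console.log(view.banner); // Disconnected: ended by host
```

Because `Connected` returns `banner: null`, rendering the view model after a successful reconnect clears the notice without a separate code path.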

### Participant Events

```javascript
// New participant joined
client.on('user-added', (payload) => {
  // payload is array of participants
  payload.forEach(user => {
    console.log('Joined:', user.displayName, 'ID:', user.userId);
    createParticipantUI(user);
  });
});

// Participant left
client.on('user-removed', (payload) => {
  payload.forEach(user => {
    console.log('Left:', user.displayName);
    removeParticipantUI(user.userId);
    // Clean up their video
    stream.detachVideo(user.userId).catch(() => {});
  });
});

// Participant updated (name, mute status, video status, etc.)
client.on('user-updated', (payload) => {
  payload.forEach(user => {
    console.log('Updated:', user);
    updateParticipantUI(user);
  });
});
```
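
The three participant events can feed one local roster keyed by `userId`. This minimal sketch merges updates into stored records and looks up stored records on removal. `createRoster` is hypothetical, and `muted` is a field of the `Participant` object.

```javascript
// Hypothetical roster fed by user-added, user-updated, and user-removed payloads
function createRoster() {
  const users = new Map();

  return {
    add(payload) {
      payload.forEach((user) => users.set(user.userId, { ...user }));
    },
    update(payload) {
      payload.forEach((change) => {
        const existing = users.get(change.userId);
        // Ignore unknown IDs so a late update cannot bring back a removed user
        if (!existing) return;
        // Merge the update into the stored record
        users.set(change.userId, { ...existing, ...change });
      });
    },
    remove(payload) {
      // Return the last known record for each removed user
      return payload.map((user) => {
        const existing = users.get(user.userId);
        users.delete(user.userId);
        return existing ?? user;
      });
    },
    list() {
      return [...users.values()];
    },
  };
}

const roster = createRoster();
roster.add([{ userId: 101, displayName: 'Ana', muted: false }]);
roster.update([{ userId: 101, displayName: 'Ana', muted: true }]);
console.log(roster.list()); // [ { userId: 101, displayName: 'Ana', muted: true } ]
```

Since updates for unknown IDs are dropped, seed the roster through `add()` with any participants you already know about after joining.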

### Video Events

```javascript
import { VideoQuality } from '@zoom/videosdk';

// Remote participant video state changed - CRITICAL
client.on('peer-video-state-change', async (payload) => {
  const { action, userId } = payload;
  
  if (action === 'Start') {
    // User started video - render it
    const element = await stream.attachVideo(userId, VideoQuality.Video_360P);
    document.getElementById(`video-${userId}`)?.appendChild(element);
  } else if (action === 'Stop') {
    // User stopped video - clean up
    await stream.detachVideo(userId);
    const container = document.getElementById(`video-${userId}`);
    if (container) container.innerHTML = '';
  }
});

// Local video capture state
client.on('video-capturing-change', (payload) => {
  const { state } = payload;
  // state: 'Started' | 'Stopped' | 'Failed'
  console.log('Video capture:', state);
});

// Video dimension changed
client.on('video-dimension-change', (payload) => {
  const { width, height, type } = payload;
  console.log('Video dimension:', width, 'x', height, type);
});
```
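
The `peer-video-state-change` handler is async, so a `Stop` event could arrive while the attach for an earlier `Start` is still pending. One way to guard against that is to chain work per user with promises. In this sketch `createKeyedQueue` is a hypothetical helper, and the timed tasks stand in for `attachVideo()` and `detachVideo()`.

```javascript
// Hypothetical helper: runs async tasks one at a time for each key
function createKeyedQueue() {
  const tails = new Map();

  return function enqueue(key, task) {
    const previous = tails.get(key) ?? Promise.resolve();
    const result = previous.then(task);

    // The stored tail never rejects, so one failure does not block later tasks
    const tail = result
      .catch(() => {})
      .then(() => {
        // Drop the entry once nothing newer is queued for this key
        if (tails.get(key) === tail) tails.delete(key);
      });
    tails.set(key, tail);

    return result;
  };
}

const delay = (ms) => new Promise((resolve) => setTimeout(resolve, ms));
const enqueue = createKeyedQueue();
const log = [];

// Simulated slow attach followed immediately by a fast detach for the same user
enqueue(101, async () => {
  await delay(20);
  log.push('attach');
});
const done = enqueue(101, async () => {
  log.push('detach');
});

done.then(() => console.log(log)); // [ 'attach', 'detach' ]
```

Using `userId` as the key preserves event order for each participant while letting different participants render in parallel.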

### Audio Events

```javascript
// Current user audio state changed
client.on('current-audio-change', (payload) => {
  const { action, type, source } = payload;
  
  switch (action) {
    case 'join':
      console.log('Joined audio via:', type); // 'computer' or 'phone'
      break;
    case 'leave':
      console.log('Left audio');
      break;
    case 'muted':
      console.log('Audio muted', source); // 'active', 'passive(mute all)', etc.
      updateMuteUI(true);
      break;
    case 'unmuted':
      console.log('Audio unmuted');
      updateMuteUI(false);
      break;
  }
});

// Host asks you to unmute
client.on('host-ask-unmute-audio', (payload) => {
  console.log('Host requested unmute:', payload.reason);
  showUnmutePrompt();
});

// Active speaker detection
client.on('active-speaker', (payload) => {
  // Array sorted by volume (loudest first)
  if (payload.length > 0) {
    const activeSpeaker = payload[0];
    highlightActiveSpeaker(activeSpeaker.userId);
  }
});

// Auto-play blocked by browser
client.on('auto-play-audio-failed', () => {
  // Show button for user to click to enable audio
  showAudioEnableButton();
});
```
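
The `current-audio-change` actions can be folded into one state object. This minimal sketch uses a hypothetical `reduceAudioState` function and assumes that a `source` starting with `passive` (as in `'passive(mute all)'`) means the local user did not mute themselves.

```javascript
// Hypothetical shape for local audio state
const initialAudioState = { joined: false, type: null, muted: false, mutedPassively: false };

// Returns a new state for each current-audio-change payload
function reduceAudioState(state, { action, type, source }) {
  switch (action) {
    case 'join':
      return { ...state, joined: true, type };
    case 'leave':
      return { ...initialAudioState };
    case 'muted':
      return {
        ...state,
        muted: true,
        // Assumption: a 'passive' prefix means the mute was not user-initiated
        mutedPassively: typeof source === 'string' && source.startsWith('passive'),
      };
    case 'unmuted':
      return { ...state, muted: false, mutedPassively: false };
    default:
      return state;
  }
}

const audioState = [
  { action: 'join', type: 'computer' },
  { action: 'muted', source: 'passive(mute all)' },
].reduce(reduceAudioState, initialAudioState);

console.log(audioState.type, audioState.mutedPassively); // computer true
```

The `mutedPassively` flag lets the UI explain a mute the user did not trigger.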

### Screen Share Events

```javascript
// Someone started/stopped sharing
client.on('active-share-change', async (payload) => {
  const { state, userId } = payload;
  
  if (state === 'Active') {
    console.log('User', userId, 'started sharing');
    const element = await stream.attachShareView(userId);
    document.getElementById('share-container').appendChild(element);
    showShareView();
  } else {
    console.log('Sharing stopped');
    await stream.detachShareView(userId);
    hideShareView();
  }
});

// You were forced to stop sharing
client.on('passively-stop-share', (payload) => {
  console.log('Forced to stop sharing:', payload);
  // Reasons: 'PrivilegeChange', 'AnotherShareStarted', etc.
});

// Share privilege changed
client.on('share-privilege-change', (payload) => {
  console.log('Share privilege:', payload.privilege);
});
```
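
If the app shows one share at a time, it helps to track whose share is on screen before attaching or detaching. This sketch compares the `state` and `userId` from the `active-share-change` payload with the sharer currently on screen. `planShareChange` is a hypothetical helper for illustration.

```javascript
// Hypothetical planner: decides which share view to detach and which to attach
function planShareChange(currentUserId, { state, userId }) {
  if (state === 'Active') {
    // Same sharer reported again: nothing to do
    if (currentUserId === userId) {
      return { detach: null, attach: null, current: userId };
    }
    // New sharer: release the previous view (null if there was none)
    return { detach: currentUserId, attach: userId, current: userId };
  }

  // Stop event for someone who is not on screen: keep the current view
  if (currentUserId !== userId) {
    return { detach: null, attach: null, current: currentUserId };
  }
  return { detach: userId, attach: null, current: null };
}

const handover = planShareChange(101, { state: 'Active', userId: 202 });
console.log(handover); // { detach: 101, attach: 202, current: 202 }

// 'Inactive' is the state when a share stops
const lateStop = planShareChange(handover.current, { state: 'Inactive', userId: 101 });
console.log(lateStop); // { detach: null, attach: null, current: 202 }
```

The handler would then call `detachShareView()` for `detach` and `attachShareView()` for `attach`, skipping whichever is `null`.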

## Chat Events

```javascript
// Received a chat message
client.on('chat-on-message', (payload) => {
  const { sender, receiver, message, timestamp, id } = payload;
  
  console.log(`[${sender.name}]: ${message}`);
  addChatMessage(payload);
});

// Chat privilege changed by host
client.on('chat-privilege-change', (payload) => {
  const { chatPrivilege } = payload;
  // ChatPrivilege.All, ChatPrivilege.NoOne, ChatPrivilege.EveryonePublicly
  updateChatUI(chatPrivilege);
});
```
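
The `id` and `timestamp` fields in the `chat-on-message` payload can keep a local chat log free of duplicates and in order. This is a minimal sketch of one possible backing store for `addChatMessage()`; `createChatLog` is hypothetical, and it assumes `id` is unique per message and `timestamp` is numeric.

```javascript
// Hypothetical chat log that drops duplicate IDs and sorts by timestamp
function createChatLog() {
  const seen = new Set();
  const messages = [];

  return {
    // Returns false when the message was already recorded
    add(payload) {
      if (seen.has(payload.id)) return false; // Assumption: id is unique per message
      seen.add(payload.id);
      messages.push(payload);
      messages.sort((a, b) => a.timestamp - b.timestamp); // Assumption: numeric timestamps
      return true;
    },
    lines() {
      return messages.map(({ sender, message }) => `[${sender.name}]: ${message}`);
    },
  };
}

const chatLog = createChatLog();
chatLog.add({ id: 'b', timestamp: 2, sender: { name: 'Ben' }, message: 'Hi Ana' });
chatLog.add({ id: 'a', timestamp: 1, sender: { name: 'Ana' }, message: 'Hello' });
chatLog.add({ id: 'a', timestamp: 1, sender: { name: 'Ana' }, message: 'Hello' }); // Duplicate
console.log(chatLog.lines()); // [ '[Ana]: Hello', '[Ben]: Hi Ana' ]
```

When rendering these lines, assign them to `textContent` rather than `innerHTML`, since message text comes from other participants.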

## Recording Events

```javascript
// Cloud recording state changed
client.on('recording-change', (payload) => {
  const { state } = payload;
  // state: 'Recording', 'Paused', 'Stopped', etc.
  
  if (state === 'Recording') {
    showRecordingIndicator();
  } else {
    hideRecordingIndicator();
  }
});

// Individual recording consent
client.on('individual-recording-change', (payload) => {
  const { state, userId } = payload;
  
  if (state === 'Ask') {
    // Host is asking for recording consent
    showRecordingConsentDialog();
  }
});
```
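
The `recording-change` handler hides the indicator for every state other than `Recording`. If you would rather keep a paused recording visible, a small mapping can separate the cases. `recordingIndicator` and its labels are hypothetical, and showing the paused state is an application choice.

```javascript
// Hypothetical mapping from recording state to indicator display
function recordingIndicator(state) {
  switch (state) {
    case 'Recording':
      return { visible: true, label: 'Recording' };
    case 'Paused':
      // Assumption: the app keeps the indicator up while recording is paused
      return { visible: true, label: 'Recording paused' };
    default:
      // 'Stopped' and any other state hide the indicator
      return { visible: false, label: '' };
  }
}

console.log(recordingIndicator('Paused').label); // Recording paused
console.log(recordingIndicator('Stopped').visible); // false
```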

## Live Transcription Events

```javascript
// Transcription status changed
client.on('caption-status', (payload) => {
  const { autoCaption, language } = payload;
  console.log('Caption enabled:', autoCaption, 'Language:', language);
});

// Received transcription text
client.on('caption-message', (payload) => {
  const { text, displayName, done, userId } = payload;
  
  // done=false means partial/interim result
  // done=true means final result
  updateTranscription(payload);
});

// Captions enabled/disabled
client.on('caption-enable', (isEnabled) => {
  console.log('Captions:', isEnabled ? 'enabled' : 'disabled');
});
```
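
The `done` flag determines whether a caption replaces the speaker's in-progress line or is committed to the transcript. This minimal sketch shows one way `updateTranscription()` could work; `createTranscript` is hypothetical, and it updates each interim result in place.

```javascript
// Hypothetical transcript: one interim line per speaker plus committed lines
function createTranscript() {
  const finalLines = [];
  const interim = new Map();

  return {
    apply({ userId, displayName, text, done }) {
      const line = `${displayName}: ${text}`;
      if (done) {
        // Final result: commit it and drop this speaker's interim line
        interim.delete(userId);
        finalLines.push(line);
      } else {
        // Interim result: update this speaker's line in place
        interim.set(userId, line);
      }
    },
    lines() {
      return [...finalLines, ...interim.values()];
    },
  };
}

const transcript = createTranscript();
transcript.apply({ userId: 101, displayName: 'Ana', text: 'Good', done: false });
transcript.apply({ userId: 101, displayName: 'Ana', text: 'Good morning', done: true });
transcript.apply({ userId: 202, displayName: 'Ben', text: 'Hi', done: false });
console.log(transcript.lines()); // [ 'Ana: Good morning', 'Ben: Hi' ]
```

Keying interim lines by `userId` keeps overlapping speakers from overwriting each other.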

## Device Events

```javascript
// Device plugged in or removed
client.on('device-change', () => {
  console.log('Device list changed');
  // Refresh device lists
  updateCameraList(stream.getCameraList());
  updateMicList(stream.getMicList());
  updateSpeakerList(stream.getSpeakerList());
});

// Device permission changed
client.on('device-permission-change', (payload) => {
  const { name, state } = payload;
  // name: 'microphone' | 'camera'
  // state: 'granted' | 'denied' | 'prompt'
  console.log(`${name} permission: ${state}`);
});
```
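
After refreshing the lists, the app may also need a fallback when the selected device was unplugged. This is a minimal sketch: `pickDevice` is hypothetical, and it assumes each list entry exposes a `deviceId` (and, for display, a `label`).

```javascript
// Hypothetical helper: keeps the current selection if it is still available
function pickDevice(devices, selectedId) {
  // Assumption: each entry has a deviceId field
  const current = devices.find((device) => device.deviceId === selectedId);
  if (current) return { device: current, changed: false };

  // Selection is gone: fall back to the first entry, or null if the list is empty
  return { device: devices[0] ?? null, changed: true };
}

// Illustrative list after a USB camera was removed
const cameras = [{ deviceId: 'builtin', label: 'Built-in camera' }];
const choice = pickDevice(cameras, 'usb-camera');
console.log(choice.device.deviceId, choice.changed); // builtin true
```

The `changed` flag tells the caller when to update the selection and notify the user.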

## Network Quality Events

```javascript
// Network quality changed
client.on('network-quality-change', (payload) => {
  const { userId, type, level } = payload;
  // type: 'uplink' | 'downlink'
  // level: 0-5 (0=unknown, 1=bad, 5=excellent)
  
  if (level <= 2) {
    showNetworkWarning(userId, type);
  }
});
```
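
The handler shows a warning on every low reading and never clears it. One way to react only to transitions is to track state for each user and direction. In this sketch `createNetworkWarnings` is hypothetical, and its default threshold of `2` mirrors the `level <= 2` check.

```javascript
// Hypothetical tracker: returns 'show', 'hide', or null when nothing changed
function createNetworkWarnings(threshold = 2) {
  const active = new Set();

  return function update({ userId, type, level }) {
    // Uplink and downlink are tracked separately for each user
    const key = `${userId}:${type}`;
    const low = level <= threshold;

    if (low && !active.has(key)) {
      active.add(key);
      return 'show';
    }
    if (!low && active.has(key)) {
      active.delete(key);
      return 'hide';
    }
    return null;
  };
}

const updateWarning = createNetworkWarnings();
const actions = [1, 2, 4, 5].map((level) =>
  updateWarning({ userId: 101, type: 'uplink', level })
);
console.log(actions); // [ 'show', null, 'hide', null ]
```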

## Statistics Events

```javascript
// Video statistics
client.on('video-statistic-data-change', (payload) => {
  const { data, type } = payload;
  // data.encoding: true=send, false=receive
  console.log('Video stats:', {
    fps: data.fps,
    resolution: `${data.width}x${data.height}`,
    bitrate: data.bitrate,
    packetLoss: data.avg_loss,
  });
});

// Audio statistics
client.on('audio-statistic-data-change', (payload) => {
  const { data, type } = payload;
  console.log('Audio stats:', {
    bitrate: data.bitrate,
    packetLoss: data.avg_loss,
    jitter: data.jitter,
  });
});
```
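
Because `data.encoding` distinguishes send from receive samples, the two directions should be averaged separately. This minimal sketch keeps a simple moving average of `data.bitrate` per direction; `createBitrateAverager`, the window size, and the sample values are assumptions for illustration.

```javascript
// Hypothetical moving average of bitrate, split by direction
function createBitrateAverager(windowSize = 5) {
  const samples = { send: [], receive: [] };

  return function record({ data }) {
    // data.encoding: true=send, false=receive
    const direction = data.encoding ? 'send' : 'receive';
    const recent = samples[direction];

    recent.push(data.bitrate);
    // Keep only the most recent windowSize samples
    if (recent.length > windowSize) recent.shift();

    const total = recent.reduce((sum, value) => sum + value, 0);
    return { direction, averageBitrate: total / recent.length };
  };
}

// Illustrative values with a window of two samples
const record = createBitrateAverager(2);
record({ data: { encoding: true, bitrate: 800 } });
record({ data: { encoding: true, bitrate: 600 } });
const latest = record({ data: { encoding: true, bitrate: 400 } });
console.log(latest); // { direction: 'send', averageBitrate: 500 }
```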

## Complete Event Handler Setup

```javascript
import { VideoQuality } from '@zoom/videosdk';

class ZoomEventHandler {
  constructor(client, stream) {
    this.client = client;
    this.stream = stream;
    this.handlers = new Map();
  }

  init() {
    this.setupConnectionEvents();
    this.setupParticipantEvents();
    this.setupVideoEvents();
    this.setupAudioEvents();
    this.setupShareEvents();
    this.setupChatEvents();
    this.setupRecordingEvents();
    this.setupDeviceEvents();
  }

  setupConnectionEvents() {
    this.on('connection-change', this.handleConnectionChange.bind(this));
  }

  setupParticipantEvents() {
    this.on('user-added', this.handleUserAdded.bind(this));
    this.on('user-removed', this.handleUserRemoved.bind(this));
    this.on('user-updated', this.handleUserUpdated.bind(this));
  }

  setupVideoEvents() {
    this.on('peer-video-state-change', this.handlePeerVideoChange.bind(this));
    this.on('video-capturing-change', this.handleCapturingChange.bind(this));
  }

  setupAudioEvents() {
    this.on('current-audio-change', this.handleAudioChange.bind(this));
    this.on('host-ask-unmute-audio', this.handleUnmuteRequest.bind(this));
    this.on('active-speaker', this.handleActiveSpeaker.bind(this));
    this.on('auto-play-audio-failed', this.handleAutoPlayFailed.bind(this));
  }

  setupShareEvents() {
    this.on('active-share-change', this.handleShareChange.bind(this));
    this.on('passively-stop-share', this.handlePassiveStopShare.bind(this));
  }

  setupChatEvents() {
    this.on('chat-on-message', this.handleChatMessage.bind(this));
    this.on('chat-privilege-change', this.handleChatPrivilegeChange.bind(this));
  }

  setupRecordingEvents() {
    this.on('recording-change', this.handleRecordingChange.bind(this));
  }

  setupDeviceEvents() {
    this.on('device-change', this.handleDeviceChange.bind(this));
  }

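  // Register a handler and track it for cleanup (one handler per event)
  on(event, handler) {
    // Remove any earlier handler so its reference is not lost when overwritten
    const previous = this.handlers.get(event);
    if (previous) this.client.off(event, previous);

    this.client.on(event, handler);
    this.handlers.set(event, handler);
  }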

  // Clean up all handlers
  destroy() {
    this.handlers.forEach((handler, event) => {
      this.client.off(event, handler);
    });
    this.handlers.clear();
  }

  // Event handlers
  handleConnectionChange(payload) {
    console.log('Connection:', payload.state, payload.reason);
  }

  handleUserAdded(payload) {
    payload.forEach(user => console.log('User joined:', user.displayName));
  }

  handleUserRemoved(payload) {
    payload.forEach(user => {
      console.log('User left:', user.displayName);
      this.stream.detachVideo(user.userId).catch(() => {});
    });
  }

  handleUserUpdated(payload) {
    payload.forEach(user => console.log('User updated:', user));
  }

  async handlePeerVideoChange(payload) {
    const { action, userId } = payload;
    if (action === 'Start') {
      const element = await this.stream.attachVideo(userId, VideoQuality.Video_360P);
      document.getElementById(`video-${userId}`)?.appendChild(element);
    } else {
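      await this.stream.detachVideo(userId);
      // Clear the container so no stale element is left behind
      document.getElementById(`video-${userId}`)?.replaceChildren();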
    }
  }

  handleCapturingChange(payload) {
    console.log('Video capture:', payload.state);
  }

  handleAudioChange(payload) {
    console.log('Audio:', payload.action, payload.type);
  }

  handleUnmuteRequest(payload) {
    console.log('Host requested unmute');
  }

  handleActiveSpeaker(payload) {
    if (payload.length > 0) {
      console.log('Active speaker:', payload[0].userId);
    }
  }

  handleAutoPlayFailed() {
    console.log('Auto-play blocked - show enable audio button');
  }

  async handleShareChange(payload) {
    const { state, userId } = payload;
    if (state === 'Active') {
      const element = await this.stream.attachShareView(userId);
      document.getElementById('share-container')?.appendChild(element);
    } else {
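      await this.stream.detachShareView(userId);
      // Clear the container so no stale element is left behind
      document.getElementById('share-container')?.replaceChildren();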
    }
  }

  handlePassiveStopShare(payload) {
    console.log('Forced to stop sharing:', payload);
  }

  handleChatMessage(payload) {
    console.log(`Chat from ${payload.sender.name}: ${payload.message}`);
  }

  handleChatPrivilegeChange(payload) {
    console.log('Chat privilege:', payload.chatPrivilege);
  }

  handleRecordingChange(payload) {
    console.log('Recording:', payload.state);
  }

  handleDeviceChange() {
    console.log('Device list changed');
  }
}

// Usage
const eventHandler = new ZoomEventHandler(client, stream);
eventHandler.init();

// Cleanup on leave
client.on('connection-change', (payload) => {
  if (payload.state === 'Closed') {
    eventHandler.destroy();
  }
});
```
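
`handlePeerVideoChange` and `handleShareChange` are async, so a rejected attach or detach call would surface as an unhandled promise rejection. A wrapper can route those failures to one place. This is a minimal sketch; `guard` and its `onError` callback are hypothetical, and the failing handler only simulates an SDK error.

```javascript
// Hypothetical wrapper: catches both thrown errors and rejected promises
function guard(event, handler, onError) {
  return async (payload) => {
    try {
      await handler(payload);
    } catch (error) {
      onError(event, error);
    }
  };
}

const errors = [];
const guarded = guard(
  'peer-video-state-change',
  async () => {
    throw new Error('attach failed'); // Simulated failure
  },
  (event, error) => errors.push(`${event}: ${error.message}`)
);

const settled = guarded({ action: 'Start', userId: 101 });
settled.then(() => console.log(errors)); // [ 'peer-video-state-change: attach failed' ]
```

If you apply this inside the class's `on()` helper, register and store the wrapped function, since that is the reference `off()` needs in `destroy()`.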

## Event Reference Table

| Event | Category | When Triggered |
|-------|----------|----------------|
| `connection-change` | Session | Connection state changes |
| `user-added` | Participant | New participant joins |
| `user-removed` | Participant | Participant leaves |
| `user-updated` | Participant | Participant properties change |
| `peer-video-state-change` | Video | Remote video starts/stops |
| `video-capturing-change` | Video | Local capture state changes |
| `video-dimension-change` | Video | Video resolution changes |
| `current-audio-change` | Audio | Local audio state changes |
| `host-ask-unmute-audio` | Audio | Host requests unmute |
| `active-speaker` | Audio | Active speaker changes |
| `auto-play-audio-failed` | Audio | Browser blocked autoplay |
| `active-share-change` | Share | Someone starts/stops sharing |
| `passively-stop-share` | Share | Forced to stop sharing |
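| `share-privilege-change` | Share | Share privilege changes |
| `chat-on-message` | Chat | Message received |
| `chat-privilege-change` | Chat | Host changes chat privilege |
| `recording-change` | Recording | Cloud recording state changes |
| `individual-recording-change` | Recording | Individual recording consent state changes |
| `caption-status` | Transcription | Transcription status changes |
| `caption-message` | Transcription | Transcription text received |
| `caption-enable` | Transcription | Captions enabled/disabled |
| `device-change` | Device | Device added/removed |
| `device-permission-change` | Device | Microphone or camera permission changes |
| `network-quality-change` | Network | Network quality changes |
| `video-statistic-data-change` | Statistics | Video statistics update |
| `audio-statistic-data-change` | Statistics | Audio statistics update |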

## Key Points

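1. **Always handle `connection-change`** - It reports reconnects, disconnects, and failed connections
2. **`peer-video-state-change` is for remote video** - Use `video-capturing-change` for your own capture state
3. **Clean up on `user-removed`** - Detach the participant's video and remove their UI
4. **Handle `auto-play-audio-failed`** - Browsers may block audio autoplay, so give the user a button to enable it
5. **Use `off()` to clean up** - Pass the same function reference given to `on()` to prevent memory leaks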

## Related Documentation

- [Session Join](session-join-pattern.md) - Initial setup
- [Video Rendering](video-rendering.md) - Video handling
- [API Reference](../references/web-reference.md) - Full API
