# Framework Integrations

Official quickstarts and patterns for popular frameworks.

## Next.js (App Router)

Official repo: [zoom/videosdk-nextjs-quickstart](https://github.com/zoom/videosdk-nextjs-quickstart)

### Project Structure

```
app/
├── api/
│   └── signature/
│       └── route.ts      # Server-side JWT generation
├── video/
│   └── page.tsx          # Video call component
├── layout.tsx
└── page.tsx

.env.local
├── ZOOM_SDK_KEY="your-key"
└── ZOOM_SDK_SECRET="your-secret"
```

### Server-Side JWT Generation (App Router)

```typescript
// app/api/signature/route.ts
import { NextRequest, NextResponse } from 'next/server';
import KJUR from 'jsrsasign';

export async function POST(request: NextRequest) {
  const { topic, role } = await request.json();
  
  const iat = Math.floor(Date.now() / 1000) - 30;
  const exp = iat + 60 * 60 * 2; // 2 hours
  
  const header = { alg: 'HS256', typ: 'JWT' };
  const payload = {
    app_key: process.env.ZOOM_SDK_KEY,
    tpc: topic,
    role_type: role || 1,
    version: 1,
    iat,
    exp,
  };
  
  const signature = KJUR.jws.JWS.sign(
    'HS256',
    JSON.stringify(header),
    JSON.stringify(payload),
    process.env.ZOOM_SDK_SECRET!
  );
  
  return NextResponse.json({ signature });
}
```

### Client Component (App Router)

```tsx
// app/video/page.tsx
'use client';

import { useEffect, useState, useRef } from 'react';
import ZoomVideo, { VideoClient, Stream, VideoQuality } from '@zoom/videosdk';

/**
 * Minimal video page: initializes the SDK on mount, joins a session on demand,
 * renders the local user's video, and leaves/destroys the client on unmount.
 */
export default function VideoPage() {
  const [client, setClient] = useState<typeof VideoClient | null>(null);
  const [stream, setStream] = useState<typeof Stream | null>(null);
  const [isJoined, setIsJoined] = useState(false);
  const containerRef = useRef<HTMLDivElement>(null);
  // Mirrors `isJoined` so the mount effect's cleanup sees the latest value
  const joinedRef = useRef(false);

  useEffect(() => {
    let cancelled = false;
    const zmClient = ZoomVideo.createClient();

    const init = async () => {
      await zmClient.init('en-US', 'Global', { patchJsMedia: true });
      // The component may have unmounted while init() was pending
      if (!cancelled) setClient(zmClient);
    };
    init().catch((error: unknown) => {
      console.error('Failed to initialize Video SDK', error);
    });

    return () => {
      cancelled = true;
      if (!joinedRef.current) {
        ZoomVideo.destroyClient();
        return;
      }
      // Leave first, then destroy even if leave() rejects
      joinedRef.current = false;
      zmClient
        .leave()
        .catch((error: unknown) => {
          console.error('Failed to leave session', error);
        })
        .finally(() => {
          ZoomVideo.destroyClient();
        });
    };
  }, []);

  /** Fetches a signature for `topic` and joins the session as `userName`. */
  const joinSession = async (topic: string, userName: string) => {
    if (!client) return;

    // Get signature from API route
    const res = await fetch('/api/signature', {
      method: 'POST',
      headers: { 'Content-Type': 'application/json' },
      body: JSON.stringify({ topic, role: 1 }),
    });
    if (!res.ok) {
      throw new Error(`Signature request failed: ${res.status}`);
    }
    const { signature } = await res.json();

    // Join session; the media stream is fetched only after join()
    await client.join(topic, signature, userName);
    joinedRef.current = true;
    const mediaStream = client.getMediaStream();
    setStream(mediaStream);
    setIsJoined(true);
  };

  /** Starts the local video and appends its element to the container. */
  const startVideo = async () => {
    if (!stream || !client) return;
    await stream.startVideo();
    const currentUser = client.getCurrentUserInfo();
    const element = await stream.attachVideo(
      currentUser.userId,
      VideoQuality.Video_360P
    );
    containerRef.current?.appendChild(element);
  };

  return (
    <div>
      {!isJoined ? (
        <button onClick={() => joinSession('my-topic', 'User')}>
          Join Session
        </button>
      ) : (
        <>
          <div ref={containerRef} />
          <button onClick={startVideo}>Start Video</button>
        </>
      )}
    </div>
  );
}
```

### SSR Considerations

**CRITICAL**: The Video SDK uses WebAssembly and must run client-side only.

```tsx
// ❌ WRONG: Importing at top level causes SSR issues
import ZoomVideo from '@zoom/videosdk';

// ✅ CORRECT: Dynamic import or use 'use client' directive
'use client';

// Or use dynamic import
const ZoomVideo = dynamic(() => import('@zoom/videosdk'), { ssr: false });
```

---

## Next.js (Pages Router)

Branch: [pages-router](https://github.com/zoom/videosdk-nextjs-quickstart/tree/pages-router)

### Server-Side JWT (Pages Router)

```typescript
// pages/api/signature.ts
import type { NextApiRequest, NextApiResponse } from 'next';
import KJUR from 'jsrsasign';

export default function handler(req: NextApiRequest, res: NextApiResponse) {
  if (req.method !== 'POST') {
    return res.status(405).json({ error: 'Method not allowed' });
  }

  const { topic, role } = req.body;
  
  const iat = Math.floor(Date.now() / 1000) - 30;
  const exp = iat + 60 * 60 * 2;
  
  const header = { alg: 'HS256', typ: 'JWT' };
  const payload = {
    app_key: process.env.ZOOM_SDK_KEY,
    tpc: topic,
    role_type: role || 1,
    version: 1,
    iat,
    exp,
  };
  
  const signature = KJUR.jws.JWS.sign(
    'HS256',
    JSON.stringify(header),
    JSON.stringify(payload),
    process.env.ZOOM_SDK_SECRET!
  );
  
  res.status(200).json({ signature });
}
```

### Client Component (Pages Router)

```tsx
// pages/video.tsx
import { useEffect, useState } from 'react';
import dynamic from 'next/dynamic';

// Dynamic import to prevent SSR issues: `ssr: false` skips this component on
// the server. Assumes ../components/Video is where the SDK is imported.
const VideoComponent = dynamic(() => import('../components/Video'), {
  ssr: false,
});

/** Page entry point; renders only the dynamically loaded video component. */
export default function VideoPage() {
  return <VideoComponent />;
}
```

---

## Vue 3 / Nuxt 3

Official repo: [zoom/videosdk-vue-nuxt-quickstart](https://github.com/zoom/videosdk-vue-nuxt-quickstart)

### Composition API Pattern

```vue
<!-- components/VideoSession.vue -->
<script setup lang="ts">
import { ref, onMounted, onUnmounted } from 'vue';
import ZoomVideo, { VideoClient, Stream, VideoQuality } from '@zoom/videosdk';

/** Values passed to `join()` when the user enters the session. */
interface VideoSessionProps {
  topic: string;
  signature: string;
  userName: string;
}

const props = defineProps<VideoSessionProps>();

// UI state read by the template
const isJoined = ref(false);
const participants = ref<any[]>([]);
const videoContainer = ref<HTMLDivElement | null>(null);

// SDK handles, null until init() / join() have completed
const client = ref<typeof VideoClient | null>(null);
const stream = ref<typeof Stream | null>(null);

/** Creates and initializes the SDK client, then subscribes to session events. */
const initClient = async () => {
  const sdkClient = ZoomVideo.createClient();
  const initOptions = { patchJsMedia: true };

  await sdkClient.init('en-US', 'Global', initOptions);
  client.value = sdkClient;

  // Any roster change refreshes the participants list
  sdkClient.on('user-added', updateParticipants);
  sdkClient.on('user-removed', updateParticipants);
  sdkClient.on('user-updated', updateParticipants);

  sdkClient.on('peer-video-state-change', handleVideoChange);
};

onMounted(initClient);

// Leave the session and release the client when the component goes away
onUnmounted(async () => {
  if (!client.value) return;

  try {
    await client.value.leave();
  } finally {
    // Release the client even if leave() rejects
    ZoomVideo.destroyClient();
  }
});

/** Copies the SDK's current user list into `participants`; no-op before init. */
const updateParticipants = () => {
  const sdkClient = client.value;
  if (!sdkClient) return;

  participants.value = sdkClient.getAllUser();
};

/**
 * Attaches a peer's video when it starts; detaches and removes it otherwise.
 *
 * @param payload - `peer-video-state-change` event with `action` and `userId`.
 */
const handleVideoChange = async (payload: { action: string; userId: number }) => {
  if (!stream.value || !videoContainer.value) return;

  if (payload.action === 'Start') {
    const element = await stream.value.attachVideo(
      payload.userId,
      VideoQuality.Video_360P
    );
    // The container may have been unmounted while attachVideo() was pending
    videoContainer.value?.appendChild(element);
  } else {
    // Remove the detached element(s) so stale players do not pile up in the DOM
    const detached = await stream.value.detachVideo(payload.userId);
    const elements = Array.isArray(detached) ? detached : [detached];
    for (const el of elements) el?.remove();
  }
};

/** Joins the session described by the props, then exposes the media stream. */
const joinSession = async () => {
  const sdkClient = client.value;
  if (sdkClient) {
    const { topic, signature, userName } = props;
    await sdkClient.join(topic, signature, userName);

    // getMediaStream() is called only once join() has resolved
    stream.value = sdkClient.getMediaStream();
    isJoined.value = true;
    updateParticipants();
  }
};

/** Starts the local video and appends its element to the video container. */
const startVideo = async () => {
  const media = stream.value;
  const sdkClient = client.value;
  if (!(media && sdkClient)) return;

  await media.startVideo();

  const { userId } = sdkClient.getCurrentUserInfo();
  const selfView = await media.attachVideo(userId, VideoQuality.Video_360P);

  const container = videoContainer.value;
  if (container) {
    container.appendChild(selfView);
  }
};

/** Flips the local audio between muted and unmuted; no-op before joining. */
const toggleMute = async () => {
  const media = stream.value;
  if (media) {
    // NOTE(review): this component never calls startAudio(); confirm whether
    // audio must be started before muting has any effect
    await (media.isAudioMuted() ? media.unmuteAudio() : media.muteAudio());
  }
};
</script>

<template>
  <div class="video-session">
    <div v-if="isJoined">
      <!-- Video elements are appended here imperatively -->
      <div ref="videoContainer" class="video-container"></div>

      <div class="participants">
        <div v-for="participant in participants" v-bind:key="participant.userId">
          {{ participant.displayName }} - {{ participant.bVideoOn ? 'Video On' : 'Video Off' }}
        </div>
      </div>

      <div class="controls">
        <button v-on:click="startVideo">Start Video</button>
        <button v-on:click="toggleMute">Toggle Mute</button>
      </div>
    </div>

    <div v-else>
      <button v-on:click="joinSession">Join Session</button>
    </div>
  </div>
</template>
```

### Nuxt 3 Plugin (Client-Only)

```typescript
// plugins/videosdk.client.ts
import ZoomVideo from '@zoom/videosdk';

/** Provides the SDK to the app; consumers read it as `$zoomVideo`. */
export default defineNuxtPlugin(() => ({
  provide: { zoomVideo: ZoomVideo },
}));
```

```vue
<!-- pages/video.vue -->
<script setup>
// Read the SDK provided by plugins/videosdk.client.ts
const nuxtApp = useNuxtApp();
const $zoomVideo = nuxtApp.$zoomVideo;

// Call $zoomVideo.createClient() etc. from client-side code such as onMounted
</script>
```

---

## Zoom For Government (ZFG)

If using Zoom For Government, you need a separate SDK key from [marketplace.zoomgov.com](https://marketplace.zoomgov.com/).

### Option 1: ZFG-Specific Package Version

```json
{
  "dependencies": {
    "@zoom/videosdk": "1.11.0-zfg"
  }
}
```

```javascript
// With the ZFG package installed, init() needs no extra options
const language = 'en-US';
const assetSource = 'Global';
client.init(language, assetSource);
```

### Option 2: Custom WebEndpoint

```javascript
// Point both the library assets and the web endpoint at zoomgov.com
const assetPath = 'https://source.zoomgov.com/videosdk/1.11.0/lib';
const initOptions = { webEndpoint: 'www.zoomgov.com' };
client.init('en-US', assetPath, initOptions);
```

---

## Official Sample Repositories

| Framework | Repository | Branch |
|-----------|------------|--------|
| Vanilla JS/TS | [videosdk-web-sample](https://github.com/zoom/videosdk-web-sample) | master |
| React | [videosdk-react](https://github.com/zoom/videosdk-react) | main |
| Next.js (App) | [videosdk-nextjs-quickstart](https://github.com/zoom/videosdk-nextjs-quickstart) | app-router |
| Next.js (Pages) | [videosdk-nextjs-quickstart](https://github.com/zoom/videosdk-nextjs-quickstart) | pages-router |
| Vue/Nuxt | [videosdk-vue-nuxt-quickstart](https://github.com/zoom/videosdk-vue-nuxt-quickstart) | main |
| UI Toolkit (React) | [videosdk-zoom-ui-toolkit-react-sample](https://github.com/zoom/videosdk-zoom-ui-toolkit-react-sample) | main |
| Auth Endpoint | [videosdk-auth-endpoint-sample](https://github.com/zoom/videosdk-auth-endpoint-sample) | main |

---

## Common Patterns Across Frameworks

### 1. Client-Side Only

The SDK must run client-side. All frameworks need to handle this:

| Framework | Solution |
|-----------|----------|
| Next.js | `'use client'` or `dynamic(..., { ssr: false })` |
| Nuxt 3 | `.client.ts` plugin or `<ClientOnly>` |
| Vue SPA | No special handling needed |

### 2. Lifecycle Management

```typescript
// Always follow this order (`...` stands for the real arguments):
const client = ZoomVideo.createClient();
await client.init(...); // wait for init() before joining
await client.join(...);
const stream = client.getMediaStream(); // ONLY after join()

// Cleanup on unmount: leave the session first, then destroy the client
await client.leave();
ZoomVideo.destroyClient();
```

### 3. Event-Driven Video Rendering

```typescript
// All frameworks should use this pattern: attach on 'Start', otherwise detach
client.on('peer-video-state-change', async ({ action, userId }) => {
  if (action === 'Start') {
    const el = await stream.attachVideo(userId, VideoQuality.Video_360P);
    container.appendChild(el);
  } else {
    // Remove the detached element(s) so stale players do not pile up in the DOM
    const detached = await stream.detachVideo(userId);
    const elements = Array.isArray(detached) ? detached : [detached];
    for (const el of elements) el?.remove();
  }
});
```

## Related Documentation

- [React Hooks](react-hooks.md) - @zoom/videosdk-react
- [Session Join](session-join-pattern.md) - Core SDK patterns
- [Video Rendering](video-rendering.md) - attachVideo() details
