# React Hooks (@zoom/videosdk-react)

The official React SDK provides custom hooks and components for integrating the Zoom Video SDK into React apps.

## Installation

```bash
npm install @zoom/videosdk
npm install https://github.com/zoom/videosdk-react/releases/download/v0.0.1/zoom-videosdk-react-0.0.1.tgz
```

**Prerequisites:**
- React 18+
- Zoom Video SDK account and credentials

## Quick Start

```tsx
import { 
  useSession, 
  useSessionUsers, 
  VideoPlayerComponent, 
  VideoPlayerContainerComponent 
} from '@zoom/videosdk-react';

function VideoChat() {
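  const { isInSession, isLoading, isError } = useSession(
    "session123",     // Session topic/ID
    "your_jwt_token", // Generate this on your server so the SDK secret never reaches the browser
    "User Name"       // Display name
  );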
  
  const participants = useSessionUsers();
  
  if (isLoading) return <div>Joining session...</div>;
  if (isError) return <div>Error joining session</div>;
  
  return (
    <div>
      {isInSession && (
        <VideoPlayerContainerComponent>
          {participants.map(participant => (
            <VideoPlayerComponent 
              key={participant.userId} 
              user={participant} 
            />
          ))}
        </VideoPlayerContainerComponent>
      )}
    </div>
  );
}
```

## Available Hooks

### useSession

Manages the lifecycle of a Zoom video session: it joins automatically and reports loading, error, and in-session state.

```tsx
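import { useSession } from '@zoom/videosdk-react';

// Call inside a component; the arguments are positional
const { isInSession, isLoading, isError, error } = useSession(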
  topic,           // Session topic/ID
  token,           // JWT authentication token
  userName,        // Display name
  sessionPassword, // Optional session password
  sessionIdleTimeoutMins, // Optional idle timeout
  {
    disableVideo: false,
    disableAudio: false,
    language: "en-US",
    dependentAssets: "Global",
    waitBeforeJoining: 0,     // Delay before auto-joining
    endSessionOnLeave: false, // End session when host leaves
  }
);
```
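
Because the options object is the sixth positional argument, passing it without a password or idle timeout requires `undefined` placeholders. A minimal sketch of a wrapper that accepts named fields instead; `toSessionArgs`, `SessionConfig`, and `SessionOptions` are hypothetical names, and the field types are assumptions inferred from the sample values rather than the SDK's own definitions.

```typescript
// Assumed shape of the options object (types inferred from the sample values)
interface SessionOptions {
  disableVideo?: boolean;
  disableAudio?: boolean;
  language?: string;
  dependentAssets?: string;
  waitBeforeJoining?: number;
  endSessionOnLeave?: boolean;
}

// Hypothetical named-field version of the useSession arguments
interface SessionConfig {
  topic: string;
  token: string;
  userName: string;
  sessionPassword?: string;
  sessionIdleTimeoutMins?: number;
  options?: SessionOptions;
}

type SessionArgs = [
  string,
  string,
  string,
  string | undefined,
  number | undefined,
  SessionOptions | undefined
];

// Hypothetical helper: omitted fields become undefined in their positional slot
function toSessionArgs(config: SessionConfig): SessionArgs {
  return [
    config.topic,
    config.token,
    config.userName,
    config.sessionPassword,
    config.sessionIdleTimeoutMins,
    config.options,
  ];
}
```

Inside a component, this could be spread into the hook: `useSession(...toSessionArgs({ topic, token, userName, options: { disableVideo: true } }))`.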

**Return values:**

| Field | Type | Description |
|-------|------|-------------|
| `isInSession` | boolean | Currently in session |
| `isLoading` | boolean | Session join in progress |
| `isError` | boolean | Error occurred |
| `error` | Error | Error object if any |
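
The three boolean flags are usually checked in a fixed order before rendering. A minimal sketch that collapses them into one value, using the same order as the Complete Example (loading, then error, then not in session); `getSessionView` and the view names are hypothetical.

```typescript
// The boolean fields returned by useSession
interface SessionFlags {
  isInSession: boolean;
  isLoading: boolean;
  isError: boolean;
}

// Hypothetical view names for the UI to switch on
type SessionView = 'joining' | 'failed' | 'idle' | 'active';

// Hypothetical helper: earlier checks take precedence over later ones
function getSessionView({ isInSession, isLoading, isError }: SessionFlags): SessionView {
  if (isLoading) return 'joining';
  if (isError) return 'failed';
  if (!isInSession) return 'idle';
  return 'active';
}
```

A single union value lets a `switch` cover every case, so no combination of flags falls through unrendered.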

### useSessionUsers

Returns a live list of all session participants. The hook keeps references stable between updates, which helps avoid unnecessary re-renders.

```tsx
const participants = useSessionUsers();

// participants is an array of Participant objects
participants.map(p => (
  <div key={p.userId}>
    {p.displayName} - {p.bVideoOn ? 'Video On' : 'Video Off'}
  </div>
));
```
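
To illustrate what reference stability means, here is one possible approach: reuse the previous object for any participant whose fields did not change. This is a sketch, not the SDK's actual implementation; `stabilize` and `ParticipantLike` are hypothetical, and only three fields are compared (with `userId` assumed to be a number).

```typescript
// Assumed subset of the Participant object
interface ParticipantLike {
  userId: number;
  displayName: string;
  bVideoOn: boolean;
}

// Hypothetical helper: keeps old references where nothing changed
function stabilize(prev: ParticipantLike[], next: ParticipantLike[]): ParticipantLike[] {
  const prevById = new Map(prev.map(p => [p.userId, p] as const));

  // Reuse the previous object when the compared fields are equal
  const merged = next.map(p => {
    const old = prevById.get(p.userId);
    return old && old.displayName === p.displayName && old.bVideoOn === p.bVideoOn ? old : p;
  });

  // Reuse the previous array when every element is the same reference in the same order
  const unchanged = merged.length === prev.length && merged.every((p, i) => p === prev[i]);
  return unchanged ? prev : merged;
}
```

`React.memo` compares props by reference, so a memoized tile that receives the same participant object can skip re-rendering when only another participant changes.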

### useMyself

Returns the local user in the current session.

```tsx
const myself = useMyself();

return (
  <div>
    {myself.userName} - {myself.bVideoOn ? 'Video On' : 'Video Off'}
  </div>
);
```
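
A common use of the local user is to render the self view separately from everyone else. A minimal sketch, assuming the list from `useSessionUsers` includes the local user and that `useMyself` can be empty before joining; `splitParticipants` is a hypothetical helper.

```typescript
// Hypothetical helper: works with any object that has a numeric userId (assumed type)
function splitParticipants<T extends { userId: number }>(
  participants: T[],
  myself: { userId: number } | null | undefined
): { local: T | undefined; remote: T[] } {
  // Without a local user, treat everyone as remote
  if (!myself) return { local: undefined, remote: participants };

  return {
    local: participants.find(p => p.userId === myself.userId),
    remote: participants.filter(p => p.userId !== myself.userId),
  };
}
```

Matching on `userId` avoids confusing two participants who share a display name.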

### useScreenShareUsers

Returns the user IDs (not participant objects) of users who are currently sharing their screen.

```tsx
const screenshareusers = useScreenShareUsers();

<ScreenShareContainerComponent>
  {screenshareusers.map(userId => (
    <ScreenSharePlayerComponent key={userId} userId={userId} />
  ))}
</ScreenShareContainerComponent>
```
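
Since each entry is only an ID, labeling a share with a name means looking it up in the participant list from `useSessionUsers`. A minimal sketch; `getSharerNames` and the `'Unknown user'` fallback are hypothetical, and IDs are assumed to be numbers.

```typescript
// Assumed subset of the Participant object
interface NamedParticipant {
  userId: number;
  displayName: string;
}

// Hypothetical helper: maps sharer IDs to display names, preserving order
function getSharerNames(sharerIds: number[], participants: NamedParticipant[]): string[] {
  const nameById = new Map(participants.map(p => [p.userId, p.displayName] as const));

  // Fall back when an ID has no matching entry in the participant list
  return sharerIds.map(id => nameById.get(id) ?? 'Unknown user');
}
```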

### useVideoState

Manages video capture state and controls.

```tsx
import { useVideoState } from '@zoom/videosdk-react';

function VideoControls() {
  const { isVideoOn, toggleVideo, setVideo } = useVideoState();

  return (
    <>
      {/* Toggle video on/off */}
      <button onClick={() => toggleVideo({ fps: 30 })}>
        {isVideoOn ? 'Turn Off Video' : 'Turn On Video'}
      </button>

      {/* Set video state explicitly */}
      <button onClick={() => setVideo(true, { fps: 15 })}>
        Enable Video
      </button>
    </>
  );
}
```

### useAudioState

Manages audio capture and mute state, with toggle and explicit setter functions for each.

```tsx
const { 
  isAudioMuted, 
  isCapturingAudio, 
  toggleMute, 
  toggleCapture,
  setMute,
  setCapture
} = useAudioState();

// Toggle mute
<button onClick={toggleMute}>
  {isAudioMuted ? 'Unmute' : 'Mute'}
</button>

// Toggle audio capture
<button onClick={toggleCapture}>
  {isCapturingAudio ? 'Stop Audio' : 'Start Audio'}
</button>
```
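
Capture and mute are tracked separately, and the Complete Example only offers mute once audio is being captured. A minimal sketch of that logic for a single button; `getAudioButton` and `AudioStateLike` are hypothetical, and the toggle functions are assumed to need no arguments.

```typescript
// Assumed subset of the useAudioState return value
interface AudioStateLike {
  isCapturingAudio: boolean;
  isAudioMuted: boolean;
  toggleCapture: () => unknown;
  toggleMute: () => unknown;
}

// Hypothetical helper: picks the label and click handler for one audio button
function getAudioButton(audio: AudioStateLike): { label: string; onClick: () => void } {
  // Start capture first; mute is only offered while capturing
  if (!audio.isCapturingAudio) {
    return { label: 'Join Audio', onClick: () => { audio.toggleCapture(); } };
  }
  return {
    label: audio.isAudioMuted ? 'Unmute' : 'Mute',
    onClick: () => { audio.toggleMute(); },
  };
}
```

Wrapping each call in an arrow function keeps React's click event from being passed to the toggle as an argument.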

### useScreenshare

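Starts screen sharing for the local user. Pass `ScreenshareRef` as the `ref` of a `LocalScreenShareComponent`, which shows the local preview.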

```tsx
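import { useScreenshare, LocalScreenShareComponent } from '@zoom/videosdk-react';

function ScreenShareControls() {
  const { ScreenshareRef, startScreenshare } = useScreenshare();

  return (
    <div>
      {/* Local preview of the shared screen */}
      <LocalScreenShareComponent ref={ScreenshareRef} />
      <button onClick={() => startScreenshare({ audio: true })}>
        Start Screen Share
      </button>
    </div>
  );
}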
```

## Components

### VideoPlayerContainerComponent

**Required container** for video players. Must wrap all `VideoPlayerComponent` instances.

```tsx
<VideoPlayerContainerComponent style={{ width: '100%', height: '400px' }}>
  {participants.map(participant => (
    <VideoPlayerComponent key={participant.userId} user={participant} />
  ))}
</VideoPlayerContainerComponent>
```

### VideoPlayerComponent

Renders the video stream of the participant passed as `user`.

```tsx
const participants = useSessionUsers();

<VideoPlayerComponent user={participants[0]} />
```

### ScreenShareContainerComponent

**Required container** for screen share players.

```tsx
<ScreenShareContainerComponent style={{ width: '100%', height: '400px' }}>
  {screenshareusers.map(userId => (
    <ScreenSharePlayerComponent key={userId} userId={userId} />
  ))}
</ScreenShareContainerComponent>
```

### ScreenSharePlayerComponent

Renders screen share streams.

```tsx
<ScreenSharePlayerComponent userId={screenshareusers[0]} />
```

## Complete Example

```tsx
import React from 'react';
import { 
  useSession, 
  useSessionUsers,
  useMyself,
  useVideoState,
  useAudioState,
  useScreenshare,
  useScreenShareUsers,
  VideoPlayerComponent, 
  VideoPlayerContainerComponent,
  ScreenSharePlayerComponent,
  ScreenShareContainerComponent,
  LocalScreenShareComponent
} from '@zoom/videosdk-react';

interface VideoCallProps {
  topic: string;
  token: string;
  userName: string;
}

export const VideoCall: React.FC<VideoCallProps> = ({ topic, token, userName }) => {
  // Session management
  const { isInSession, isLoading, isError, error } = useSession(
    topic, 
    token, 
    userName,
    undefined, // no password
    undefined, // default idle timeout
    {
      disableVideo: false,
      disableAudio: false,
    }
  );

  // Participants
  const participants = useSessionUsers();
  const myself = useMyself();
  const screenshareUsers = useScreenShareUsers();

  // Media controls
  const { isVideoOn, toggleVideo } = useVideoState();
  const { isAudioMuted, isCapturingAudio, toggleMute, toggleCapture } = useAudioState();
  const { ScreenshareRef, startScreenshare } = useScreenshare();

  // Loading state
  if (isLoading) {
    return <div className="loading">Joining session...</div>;
  }

  // Error state
  if (isError) {
    return <div className="error">Error: {error?.message}</div>;
  }

  // Not in session
  if (!isInSession) {
    return <div>Not in session</div>;
  }

  return (
    <div className="video-call">
      {/* Video Grid */}
      <VideoPlayerContainerComponent className="video-grid">
        {participants.map(participant => (
          <div key={participant.userId} className="video-tile">
            <VideoPlayerComponent user={participant} />
            <div className="participant-name">{participant.displayName}</div>
          </div>
        ))}
      </VideoPlayerContainerComponent>

      {/* Screen Share */}
      {screenshareUsers.length > 0 && (
        <ScreenShareContainerComponent className="screenshare-view">
          {screenshareUsers.map(userId => (
            <ScreenSharePlayerComponent key={userId} userId={userId} />
          ))}
        </ScreenShareContainerComponent>
      )}

      {/* Local Screen Share Preview */}
      <LocalScreenShareComponent ref={ScreenshareRef} />

      {/* Controls */}
      <div className="controls">
        {/* Audio */}
        {!isCapturingAudio ? (
          <button onClick={toggleCapture}>Join Audio</button>
        ) : (
          <button onClick={toggleMute}>
            {isAudioMuted ? '🔇 Unmute' : '🔊 Mute'}
          </button>
        )}

        {/* Video */}
        <button onClick={() => toggleVideo()}>
          {isVideoOn ? '📹 Stop Video' : '📷 Start Video'}
        </button>

        {/* Screen Share */}
        <button onClick={() => startScreenshare({ audio: true })}>
          🖥️ Share Screen
        </button>
      </div>

      {/* Participant Info */}
      <div className="info">
        <p>Logged in as: {myself?.userName}</p>
        <p>Participants: {participants.length}</p>
      </div>
    </div>
  );
};
```

## Interoperability with @zoom/videosdk

The React SDK works alongside the core `@zoom/videosdk` package. Use the hooks for common patterns and the core client for features the hooks do not cover, such as chat and recording:

```tsx
import ZoomVideo from '@zoom/videosdk';
import { useSession, useSessionUsers } from '@zoom/videosdk-react';

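function Session({ topic, token, userName }: { topic: string; token: string; userName: string }) {
  // Use React hooks for common patterns (hooks must be called inside a component)
  const { isInSession } = useSession(topic, token, userName);
  const participants = useSessionUsers();

  // Access the underlying client for advanced features
  const client = ZoomVideo.createClient();
  const chatClient = client.getChatClient();
  const recordingClient = client.getRecordingClient();

  return <p>{isInSession ? `Participants: ${participants.length}` : 'Not in session'}</p>;
}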
```
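
State from the hooks can gate calls into the core client. A minimal sketch that sends a chat message only while in session; `sendChat` and the two interfaces are hypothetical, and it assumes the chat client exposes a `sendToAll(text)` method that returns a promise, so check the core SDK reference before relying on it.

```typescript
// Assumed subset of the core chat client API
interface ChatClientLike {
  sendToAll(text: string): Promise<unknown>;
}

// Assumed subset of the client returned by ZoomVideo.createClient()
interface ClientLike {
  getChatClient(): ChatClientLike;
}

// Hypothetical helper: returns null when there is nothing to send
function sendChat(client: ClientLike, isInSession: boolean, text: string): Promise<unknown> | null {
  const message = text.trim();

  // Skip the call outside a session or for blank input
  if (!isInSession || message === '') return null;
  return client.getChatClient().sendToAll(message);
}
```

Depending on a narrow interface rather than the full client type also makes the helper easy to unit test with a stub.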

## Project Structure

Source layout of the `@zoom/videosdk-react` package:

```
src/
├── components/          # React components
│   ├── VideoPlayerComponent
│   ├── VideoPlayerContainerComponent
│   ├── ScreenSharePlayerComponent
│   ├── ScreenShareContainerComponent
│   └── LocalScreenShareComponent
├── hooks/               # Custom React hooks
│   ├── useSession
│   ├── useSessionUsers
│   ├── useMyself
│   ├── useVideoState
│   ├── useAudioState
│   ├── useScreenshare
│   └── useScreenShareUsers
└── index.ts             # Main exports
```

## Key Benefits

| Benefit | Description |
|---------|-------------|
| **Simplified State** | Automatic participant state management |
| **Reference Stability** | Hooks return stable references, reducing unnecessary re-renders |
| **TypeScript Support** | Full type definitions included |
| **Flexible** | Use alongside core SDK |
| **Customizable** | Components accept standard React props |

## Official Repository

- **GitHub**: [zoom/videosdk-react](https://github.com/zoom/videosdk-react)

## Related Documentation

- [Session Join Pattern](session-join-pattern.md) - Manual SDK usage
- [Video Rendering](video-rendering.md) - Manual attachVideo() patterns
- [Event Handling](event-handling.md) - Event patterns
