# Cloud Recording

Complete guide to controlling cloud recording in the Zoom Video SDK for Web.

## Prerequisites

- Cloud recording must be enabled on your Zoom account
- User must have recording privileges (typically host/manager)

## Getting the Recording Client

```javascript
// Get the recording client after joining the session.
// All start/stop/pause/resume and consent calls are made on this object.
const recordingClient = client.getRecordingClient();
```

## Basic Operations

### Check Recording Capability

```javascript
// Log a notice when the SDK reports that cloud recording cannot be started
if (!recordingClient.canStartRecording()) {
  console.log('Cloud recording not enabled for this session');
}
```

### Start Recording

```javascript
// Start cloud recording and log the outcome
try {
  await recordingClient.startCloudRecording();
  // Only reached when the call resolves
  console.log('Recording started');
} catch (error) {
  // The failure is logged, not rethrown
  console.error('Failed to start recording:', error);
}
```

### Stop Recording

```javascript
// Stop cloud recording and log the outcome
try {
  await recordingClient.stopCloudRecording();
  // Only reached when the call resolves
  console.log('Recording stopped');
} catch (error) {
  // The failure is logged, not rethrown
  console.error('Failed to stop recording:', error);
}
```

### Pause/Resume Recording

```javascript
// Pause the recording; log a rejection instead of leaving it unhandled
try {
  await recordingClient.pauseCloudRecording();
} catch (error) {
  console.error('Failed to pause recording:', error);
}

// Resume the recording; log a rejection instead of leaving it unhandled
try {
  await recordingClient.resumeCloudRecording();
} catch (error) {
  console.error('Failed to resume recording:', error);
}
```

### Get Recording Status

```javascript
import { RecordingStatus } from '@zoom/videosdk';

// Read the current cloud recording status and log a matching message.
// Any other status value produces no output.
const status = recordingClient.getCloudRecordingStatus();

if (status === RecordingStatus.Recording) {
  console.log('Currently recording');
} else if (status === RecordingStatus.Paused) {
  console.log('Recording paused');
} else if (status === RecordingStatus.Stopped) {
  console.log('Not recording');
}
```

## Recording Events

### Recording State Changes

```javascript
// Update the recording indicator whenever the recording state changes.
// States other than the three below are ignored.
client.on('recording-change', ({ state }) => {
  if (state === 'Recording') {
    showRecordingIndicator();
  } else if (state === 'Paused') {
    showPausedIndicator();
  } else if (state === 'Stopped') {
    hideRecordingIndicator();
  }
});
```

### Individual Recording Consent

When individual recording is enabled, participants must consent:

```javascript
// Handle individual recording consent requests and responses.
// States other than the three below are ignored.
client.on('individual-recording-change', ({ state, userId }) => {
  if (state === 'Ask') {
    // The host wants your consent: prompt the local user
    showRecordingConsentDialog();
  } else if (state === 'Accept') {
    // The user identified by userId gave consent
    console.log('User', userId, 'accepted recording');
  } else if (state === 'Decline') {
    // The user identified by userId refused consent
    console.log('User', userId, 'declined recording');
  }
});
```

### Respond to Recording Consent

```javascript
// These two calls are alternatives: call the one matching the user's choice.

// Accept individual recording
await recordingClient.acceptIndividualRecording();

// Decline individual recording
await recordingClient.declineIndividualRecording();
```

## Complete Recording Manager

```javascript
import { RecordingStatus } from '@zoom/videosdk';

/**
 * Wraps the recording client, tracks the latest recording status and
 * forwards recording events to optional callbacks.
 * Call init() before any other method and destroy() when finished.
 */
class RecordingManager {
  /**
   * @param {object} client - Client providing getRecordingClient(), on() and off().
   */
  constructor(client) {
    this.client = client;
    this.recordingClient = null;
    this.currentStatus = RecordingStatus.Stopped;
    this.onStatusChange = null;
    this.onConsentRequired = null;
    this.listenersAttached = false;

    // Handlers are stored on the instance so the same references can be
    // passed to client.off() in destroy().

    // Recording state changes
    this.handleRecordingChange = (payload) => {
      this.currentStatus = payload.state;

      if (this.onStatusChange) {
        this.onStatusChange(payload.state);
      }
    };

    // Individual recording consent
    this.handleIndividualRecordingChange = (payload) => {
      if (payload.state === 'Ask' && this.onConsentRequired) {
        this.onConsentRequired();
      }
    };
  }

  /** Fetches the recording client, reads the initial status and subscribes to events. */
  init() {
    this.recordingClient = this.client.getRecordingClient();
    this.currentStatus = this.recordingClient.getCloudRecordingStatus();
    this.setupEventListeners();
  }

  /** Subscribes to recording events; does nothing if already subscribed. */
  setupEventListeners() {
    if (this.listenersAttached) {
      return;
    }

    this.client.on('recording-change', this.handleRecordingChange);
    this.client.on('individual-recording-change', this.handleIndividualRecordingChange);
    this.listenersAttached = true;
  }

  /** Unsubscribes from recording events; does nothing if not subscribed. */
  destroy() {
    if (!this.listenersAttached) {
      return;
    }

    this.client.off('recording-change', this.handleRecordingChange);
    this.client.off('individual-recording-change', this.handleIndividualRecordingChange);
    this.listenersAttached = false;
  }

  /** @returns The result of recordingClient.canStartRecording(). */
  canStartRecording() {
    return this.recordingClient.canStartRecording();
  }

  /** @returns {boolean} True when the last known status is "Recording". */
  isRecording() {
    return this.currentStatus === 'Recording' ||
           this.currentStatus === RecordingStatus.Recording;
  }

  /** @returns {boolean} True when the last known status is "Paused". */
  isPaused() {
    return this.currentStatus === 'Paused' ||
           this.currentStatus === RecordingStatus.Paused;
  }

  /**
   * Starts cloud recording.
   * @throws {Error} If recording is unavailable or already running.
   */
  async start() {
    if (!this.canStartRecording()) {
      throw new Error('Cloud recording not available');
    }

    if (this.isRecording()) {
      throw new Error('Already recording');
    }

    await this.recordingClient.startCloudRecording();
  }

  /**
   * Stops a running or paused recording.
   * @throws {Error} If the status is neither recording nor paused.
   */
  async stop() {
    if (!this.isRecording() && !this.isPaused()) {
      throw new Error('Not currently recording');
    }

    await this.recordingClient.stopCloudRecording();
  }

  /**
   * Pauses a running recording.
   * @throws {Error} If the status is not recording.
   */
  async pause() {
    if (!this.isRecording()) {
      throw new Error('Not currently recording');
    }

    await this.recordingClient.pauseCloudRecording();
  }

  /**
   * Resumes a paused recording.
   * @throws {Error} If the status is not paused.
   */
  async resume() {
    if (!this.isPaused()) {
      throw new Error('Recording not paused');
    }

    await this.recordingClient.resumeCloudRecording();
  }

  /** Accepts the individual recording request. */
  async acceptConsent() {
    await this.recordingClient.acceptIndividualRecording();
  }

  /** Declines the individual recording request. */
  async declineConsent() {
    await this.recordingClient.declineIndividualRecording();
  }

  /** @returns The status read from the recording client, not the cached currentStatus. */
  getStatus() {
    return this.recordingClient.getCloudRecordingStatus();
  }
}

// Usage
const recordingManager = new RecordingManager(client);

// RecordingManager throws Error objects (with `message`), while SDK errors
// carry a `type` field.
const describeError = (error) =>
  error?.message ?? error?.type ?? String(error);

// Assign callbacks before init() attaches the event listeners
recordingManager.onStatusChange = (status) => {
  updateRecordingUI(status);
};

recordingManager.onConsentRequired = () => {
  showConsentDialog({
    onAccept: async () => {
      try {
        await recordingManager.acceptConsent();
      } catch (error) {
        alert(describeError(error));
      }
    },
    onDecline: async () => {
      try {
        await recordingManager.declineConsent();
      } catch (error) {
        alert(describeError(error));
      }
    },
  });
};

recordingManager.init();

// UI handlers
document.getElementById('start-recording').onclick = async () => {
  try {
    await recordingManager.start();
  } catch (error) {
    alert(describeError(error));
  }
};

document.getElementById('stop-recording').onclick = async () => {
  try {
    await recordingManager.stop();
  } catch (error) {
    alert(describeError(error));
  }
};
```

## React Component

```typescript
import React, { useState, useEffect } from 'react';
import { VideoClient, RecordingStatus } from '@zoom/videosdk';

/** Props for the RecordingControls component. */
interface RecordingControlsProps {
  /** Client used to get the recording client and subscribe to recording events. */
  client: typeof VideoClient;
  /** Start/pause/resume/stop buttons are rendered only when this is true. */
  isHost: boolean;
}

/**
 * Renders a recording indicator, host-only recording buttons and the
 * individual recording consent dialog.
 *
 * @param client - Client used for recording calls and event subscriptions.
 * @param isHost - Whether the recording buttons may be shown.
 */
export const RecordingControls: React.FC<RecordingControlsProps> = ({
  client,
  isHost
}) => {
  const [status, setStatus] = useState<RecordingStatus>(RecordingStatus.Stopped);
  const [canRecord, setCanRecord] = useState(false);
  const [showConsent, setShowConsent] = useState(false);

  // Memoized because it is an effect dependency: fetch it once per client
  // rather than on every render.
  const recordingClient = React.useMemo(() => client.getRecordingClient(), [client]);

  useEffect(() => {
    // Initial state
    setStatus(recordingClient.getCloudRecordingStatus());
    setCanRecord(recordingClient.canStartRecording());

    // Listen for changes
    const handleRecordingChange = (payload: { state: RecordingStatus }) => {
      setStatus(payload.state);
    };

    const handleIndividualRecording = (payload: { state: string }) => {
      if (payload.state === 'Ask') {
        setShowConsent(true);
      }
    };

    client.on('recording-change', handleRecordingChange);
    client.on('individual-recording-change', handleIndividualRecording);

    return () => {
      client.off('recording-change', handleRecordingChange);
      client.off('individual-recording-change', handleIndividualRecording);
    };
  }, [client, recordingClient]);

  const startRecording = async () => {
    try {
      await recordingClient.startCloudRecording();
    } catch (error) {
      console.error('Start recording failed:', error);
    }
  };

  const stopRecording = async () => {
    try {
      await recordingClient.stopCloudRecording();
    } catch (error) {
      console.error('Stop recording failed:', error);
    }
  };

  const pauseRecording = async () => {
    try {
      await recordingClient.pauseCloudRecording();
    } catch (error) {
      console.error('Pause recording failed:', error);
    }
  };

  const resumeRecording = async () => {
    try {
      await recordingClient.resumeCloudRecording();
    } catch (error) {
      console.error('Resume recording failed:', error);
    }
  };

  // On failure the dialog stays open so the user can try again
  const acceptConsent = async () => {
    try {
      await recordingClient.acceptIndividualRecording();
      setShowConsent(false);
    } catch (error) {
      console.error('Accept recording consent failed:', error);
    }
  };

  const declineConsent = async () => {
    try {
      await recordingClient.declineIndividualRecording();
      setShowConsent(false);
    } catch (error) {
      console.error('Decline recording consent failed:', error);
    }
  };

  const isRecording = status === RecordingStatus.Recording;
  const isPaused = status === RecordingStatus.Paused;

  return (
    <div className="recording-controls">
      {/* Recording indicator */}
      {(isRecording || isPaused) && (
        <div className={`recording-indicator ${isPaused ? 'paused' : ''}`}>
          <span className="recording-dot" />
          {isPaused ? 'Recording Paused' : 'Recording'}
        </div>
      )}

      {/* Host controls */}
      {isHost && canRecord && (
        <div className="recording-buttons">
          {!isRecording && !isPaused && (
            <button onClick={startRecording}>Start Recording</button>
          )}

          {isRecording && (
            <>
              <button onClick={pauseRecording}>Pause</button>
              <button onClick={stopRecording}>Stop</button>
            </>
          )}

          {isPaused && (
            <>
              <button onClick={resumeRecording}>Resume</button>
              <button onClick={stopRecording}>Stop</button>
            </>
          )}
        </div>
      )}

      {/* Consent dialog */}
      {showConsent && (
        <div className="consent-dialog">
          <p>The host would like to record this session. Do you consent?</p>
          <button onClick={acceptConsent}>Accept</button>
          <button onClick={declineConsent}>Decline</button>
        </div>
      )}
    </div>
  );
};
```

## Key Points

1. **Check `canStartRecording()` first** - Recording must be enabled on the account
2. **Only the host or a manager can control recording** - Regular participants can only accept or decline consent requests
3. **Handle consent for individual recording** - Listen to `individual-recording-change`
4. **Show recording indicator** - Let participants know they're being recorded
5. **Recordings are available in the Zoom portal** - After the session ends, recordings appear in your account

## Error Handling

```javascript
// Report known failures by error type and rethrow anything unrecognized
try {
  await recordingClient.startCloudRecording();
} catch (error) {
  if (error.type === 'INVALID_OPERATION') {
    // Recording not available or already recording
    console.error('Cannot start recording right now:', error);
  } else if (error.type === 'INSUFFICIENT_PRIVILEGES') {
    // User doesn't have permission to record
    console.error('Not permitted to start recording:', error);
  } else {
    // Don't silently swallow unexpected errors
    throw error;
  }
}
```

## Related Documentation

- [Event Handling](event-handling.md) - Recording events
- [API Reference](../references/web-reference.md) - Full RecordingClient API
