# Screen Share

Complete guide to sending and receiving screen shares in the Zoom Video SDK for Web.

## Overview

Screen sharing involves two distinct operations:
1. **Sending** - Sharing your screen with others (`startShareScreen`)
2. **Receiving** - Viewing others' shared screens (`startShareView` or `attachShareView`)

## Sending Screen Share

### Basic Screen Share

```javascript
// Get the media stream
const stream = client.getMediaStream();

// Provide both a canvas and a video element for the local share preview
const shareCanvas = document.getElementById('share-canvas');
const shareVideo = document.getElementById('share-video');

// Start sharing. The SDK reports which element type the current browser needs.
await stream.startShareScreen(
  stream.isStartShareScreenWithVideoElement() ? shareVideo : shareCanvas,
);
```

### With Options

```javascript
await stream.startShareScreen(shareCanvas, {
  displaySurface: 'monitor',  // 'monitor' | 'window' | 'browser'
  audio: true,                // Share system/tab audio
  optimizedForSharedVideo: true,  // Optimize for video content
});
```

### Stop Sharing

```javascript
// Stop sending your own screen share
await stream.stopShareScreen();
```

### Pause/Resume

```javascript
// Pause your outgoing screen share
await stream.pauseShareScreen();

// Resume the paused screen share
await stream.resumeShareScreen();
```

## Receiving Screen Share

### Method 1: Canvas-based (Legacy)

```javascript
// Canvas that the received share is drawn onto
const receiveCanvas = document.getElementById('share-view-canvas');

// Start or stop rendering as the active share changes
const onActiveShareChange = async ({ state, userId }) => {
  switch (state) {
    case 'Active':
      // Render this user's share onto the canvas
      await stream.startShareView(receiveCanvas, userId);
      break;
    case 'Inactive':
      // Nothing left to render
      await stream.stopShareView();
      break;
  }
};

client.on('active-share-change', onActiveShareChange);
```

### Method 2: VideoPlayer-based (Recommended - SDK 2.2.10+)

```javascript
// Attach or detach the share view as the active share changes
client.on('active-share-change', async ({ state, userId }) => {
  if (state === 'Active') {
    // attachShareView resolves with the VideoPlayer element to mount
    const player = await stream.attachShareView(userId);
    const container = document.getElementById('share-container');
    container.appendChild(player);
    return;
  }

  if (state !== 'Inactive') return;

  // Handle one element, several elements, or nothing at all
  const detached = await stream.detachShareView(userId);
  if (!detached) return;

  const players = Array.isArray(detached) ? detached : [detached];
  for (const player of players) {
    player.remove();
  }
});
```

## Complete Example

```javascript
import ZoomVideo from '@zoom/videosdk';

class ScreenShareManager {
  constructor(client) {
    this.client = client;
    this.stream = null;
    this.isSharing = false;
    this.activeShareUserId = null;
  }

  init() {
    this.stream = this.client.getMediaStream();
    this.setupEventListeners();
  }

  setupEventListeners() {
    // When someone starts/stops sharing
    this.client.on('active-share-change', async (payload) => {
      const { state, userId } = payload;
      console.log('Share change:', state, 'from user:', userId);
      
      if (state === 'Active') {
        this.activeShareUserId = userId;
        await this.renderReceivedShare(userId);
      } else {
        await this.stopRenderingShare();
        this.activeShareUserId = null;
      }
    });

    // When share content changes (e.g., user switches windows)
    this.client.on('share-content-change', (payload) => {
      console.log('Share content changed for user:', payload.userId);
    });

    // When share dimension changes
    this.client.on('share-content-dimension-change', (payload) => {
      console.log('Share dimension:', payload.width, 'x', payload.height);
      // Resize container if needed
    });

    // When you're forced to stop sharing
    this.client.on('passively-stop-share', (payload) => {
      console.log('Forced to stop sharing. Reason:', payload);
      this.isSharing = false;
    });

    // Share privilege changes
    this.client.on('share-privilege-change', (payload) => {
      console.log('Share privilege:', payload.privilege);
    });
  }

  async startSharing() {
    // Check privilege first
    const privilege = this.stream.getSharePrivilege();
    if (privilege === 0) {
      throw new Error('Sharing not allowed - host has disabled it');
    }

    // Check if share is locked
    if (this.stream.isShareLocked()) {
      throw new Error('Sharing is locked by host');
    }

    const canvas = document.getElementById('share-preview-canvas');
    
    try {
      await this.stream.startShareScreen(canvas, {
        audio: true,
      });
      this.isSharing = true;
      console.log('Screen share started');
    } catch (error) {
      console.error('Failed to start screen share:', error);
      
      if (error.type === 'INVALID_OPERATION' && error.reason?.includes('extension')) {
        // Chrome extension required (legacy browsers)
        console.log('Install extension from:', error.extensionUrl);
      }
      
      throw error;
    }
  }

  async stopSharing() {
    if (!this.isSharing) return;
    
    await this.stream.stopShareScreen();
    this.isSharing = false;
    console.log('Screen share stopped');
  }

  async renderReceivedShare(userId) {
    const container = document.getElementById('share-view-container');
    
    try {
      // Use attachShareView for VideoPlayer-based rendering (SDK 2.2.10+)
      const element = await this.stream.attachShareView(userId);
      container.innerHTML = '';
      container.appendChild(element);
      container.style.display = 'block';
    } catch (error) {
      console.error('Failed to render share view:', error);
    }
  }

  async stopRenderingShare() {
    if (!this.activeShareUserId) return;
    
    const container = document.getElementById('share-view-container');
    container.style.display = 'none';
    
    try {
      await this.stream.detachShareView(this.activeShareUserId);
      container.innerHTML = '';
    } catch (error) {
      console.error('Failed to detach share view:', error);
    }
  }

  // Get who is currently sharing
  getShareUserList() {
    return this.stream.getShareUserList();
  }

  // Get active sharer's user ID
  getActiveShareUserId() {
    return this.stream.getActiveShareUserId();
  }
}

// Usage
const shareManager = new ScreenShareManager(client);
shareManager.init();

// Both methods can reject, so catch here to avoid unhandled promise rejections
document.getElementById('share-btn').onclick = async () => {
  try {
    await shareManager.startSharing();
  } catch (error) {
    console.error('Could not start sharing:', error);
  }
};

document.getElementById('stop-share-btn').onclick = async () => {
  try {
    await shareManager.stopSharing();
  } catch (error) {
    console.error('Could not stop sharing:', error);
  }
};
```

## Share with Audio

```javascript
// Share screen with system/tab audio
await stream.startShareScreen(canvas, {
  audio: true,
});

// Check share audio status
const audioStatus = stream.getShareAudioStatus();
console.log('Share audio:', audioStatus);

// Mute/unmute share audio
await stream.muteShareAudio();   // Mute
await stream.unmuteShareAudio(); // Unmute
```

## Share Privilege Management (Host Only)

```javascript
import { SharePrivilege } from '@zoom/videosdk';

// Get current privilege
const privilege = stream.getSharePrivilege();

// Set privilege (host only)
await stream.setSharePrivilege(SharePrivilege.Unlocked);     // Anyone can share
await stream.setSharePrivilege(SharePrivilege.Locked);       // Only host can share
await stream.setSharePrivilege(SharePrivilege.OneParticipant); // One at a time

// Lock/unlock share (host only)
await stream.lockShare(true);  // Only host can share
await stream.lockShare(false); // Anyone can share
```

## Multiple Share Views (SDK 2.2.10+)

```javascript
// Check max renderable share views
const maxViews = stream.getMaxRenderableShareViews();
console.log('Can render up to', maxViews, 'share views');

// Get list of users who are sharing
const sharers = stream.getShareUserList();

// Render multiple share views, staying within the reported limit
const multiShareContainer = document.getElementById('multi-share-container');
for (const sharer of sharers.slice(0, maxViews)) {
  const element = await stream.attachShareView(sharer.userId);
  multiShareContainer.appendChild(element);
}
```

## Share Quality Optimization

```javascript
import { VideoQuality } from '@zoom/videosdk';

// Check if optimization is supported before turning it on
const isSupported = stream.isSupportOptimizedForSharedVideo();

if (isSupported) {
  // Optimize for video content (movies, animations)
  await stream.enableOptimizeForSharedVideo(true);
}

// Check if optimized
const isOptimized = stream.isOptimizeForSharedVideoEnabled();

// Update shared video quality
await stream.updateSharedVideoQuality(VideoQuality.Video_720P);
```

## Screenshot Share View

```javascript
// Take screenshot of active share
const blob = await stream.screenshotShareView();

// Convert to image
const url = URL.createObjectURL(blob);
const img = document.createElement('img');

// Release the object URL once the image no longer needs it
const releaseUrl = () => URL.revokeObjectURL(url);
img.onload = releaseUrl;
img.onerror = releaseUrl;

img.src = url;
document.body.appendChild(img);
```

## React Component

```typescript
import React, { useEffect, useRef, useState } from 'react';
import { VideoClient, Stream } from '@zoom/videosdk';

/** Props for the ScreenShare component. */
interface ScreenShareProps {
  /** SDK client, used to subscribe to share events. */
  client: typeof VideoClient;
  /** Media stream, used to start/stop sharing and attach/detach share views. */
  stream: typeof Stream;
}

/**
 * Start/stop controls for the local share, plus a view of the active remote share.
 */
export const ScreenShare: React.FC<ScreenShareProps> = ({ client, stream }) => {
  const containerRef = useRef<HTMLDivElement>(null);
  const [isSharing, setIsSharing] = useState(false);
  const [activeShareUserId, setActiveShareUserId] = useState<number | null>(null);

  // Mirror SDK events into React state
  useEffect(() => {
    const handleShareChange = (payload: { state: string; userId: number }) => {
      setActiveShareUserId(payload.state === 'Active' ? payload.userId : null);
    };

    const handlePassiveStop = () => {
      setIsSharing(false);
    };

    client.on('active-share-change', handleShareChange);
    client.on('passively-stop-share', handlePassiveStop);

    return () => {
      client.off('active-share-change', handleShareChange);
      client.off('passively-stop-share', handlePassiveStop);
    };
  }, [client]);

  // Attach in an effect: the container is rendered conditionally, so its ref
  // is only set after activeShareUserId has been committed
  useEffect(() => {
    const container = containerRef.current;
    if (activeShareUserId === null || !container) return;

    let cancelled = false;

    const attach = async () => {
      try {
        const element = await stream.attachShareView(activeShareUserId);
        // The sharer may have changed while we were waiting
        if (cancelled) return;
        container.innerHTML = '';
        container.appendChild(element as HTMLElement);
      } catch (error) {
        console.error('Failed to render share view:', error);
      }
    };
    const attaching = attach();

    // Runs when sharing stops, the sharer changes, or the component unmounts
    return () => {
      cancelled = true;
      container.innerHTML = '';
      attaching
        .then(() => stream.detachShareView(activeShareUserId))
        .catch((error) => console.error('Failed to detach share view:', error));
    };
  }, [stream, activeShareUserId]);

  const startShare = async () => {
    try {
      // The SDK reports which element type the current browser needs
      const preview = document.createElement(
        stream.isStartShareScreenWithVideoElement() ? 'video' : 'canvas',
      );
      await stream.startShareScreen(preview);
      setIsSharing(true);
    } catch (error) {
      console.error('Share failed:', error);
    }
  };

  const stopShare = async () => {
    await stream.stopShareScreen();
    setIsSharing(false);
  };

  return (
    <div className="screen-share">
      <div className="controls">
        {isSharing ? (
          <button onClick={stopShare}>Stop Sharing</button>
        ) : (
          <button onClick={startShare}>Share Screen</button>
        )}
      </div>

      {activeShareUserId !== null && (
        <div
          ref={containerRef}
          className="share-view"
          style={{ width: '100%', aspectRatio: '16/9', background: '#000' }}
        />
      )}
    </div>
  );
};
```

## Key Events

| Event | When | Payload |
|-------|------|---------|
| `active-share-change` | Someone starts/stops sharing | `{ state: 'Active' \| 'Inactive', userId }` |
| `share-content-change` | Sharer switches window/tab | `{ userId }` |
| `share-content-dimension-change` | Share resolution changes | `{ width, height, type }` |
| `passively-stop-share` | You're forced to stop | `PassiveStopShareReason` enum |
| `share-privilege-change` | Host changes share settings | `{ privilege }` |
| `peer-share-state-change` | Peer share state changes | `{ action: 'Start' \| 'Stop', userId }` |
| `share-audio-change` | Share audio state changes | `{ state: 'on' \| 'off' }` |

## Key Points

1. **Two methods for receiving**: Canvas-based (`startShareView`) or VideoPlayer-based (`attachShareView`)
2. **Check privileges first**: Use `getSharePrivilege()` and `isShareLocked()` before attempting to share
3. **Handle `passively-stop-share`**: You may be forced to stop sharing by the host
4. **Share audio requires user gesture**: Browsers require user interaction to share audio
5. **Different from video**: Screen share uses its own canvas/container, separate from the one used for video

## Related Documentation

- [Video Rendering](video-rendering.md) - Video handling
- [Event Handling](event-handling.md) - All events
- [Common Issues](../troubleshooting/common-issues.md) - Troubleshooting
