# Session Join Pattern

Complete working example for joining a Zoom Video SDK session.

## Prerequisites

1. Video SDK credentials from [Marketplace](https://marketplace.zoom.us/)
2. Video SDK JWT (the session signature) generated server-side
3. Modern browser (Chrome 80+, Firefox 75+, Safari 14+, Edge 80+)

## Complete Example

```javascript
import ZoomVideo, { VideoQuality } from '@zoom/videosdk';

// Module state: `client` is set by initializeSDK(), `stream` by joinSession()
let client = null,
  stream = null;

// Options object passed as the third argument of client.init()
const mediaOptions = {
  patchJsMedia: true,
  // webrtc: true,  // Enable for HD video
};

// Arguments for client.init().
// dependentAssets may also be 'CDN', 'CN', or a custom path.
const config = { language: 'en-US', dependentAssets: 'Global', options: mediaOptions };

/**
 * Create and initialize the SDK client (call once).
 * @returns {Promise<object>} The client, also stored in the module-level `client`
 * @throws {Error} If the system requirements check reports no video or no audio support
 */
async function initializeSDK() {
  // Step 1: Create client (singleton)
  client = ZoomVideo.createClient();

  // Optional: stop before init() when the browser cannot do both video and audio
  const { video: videoSupported, audio: audioSupported } = ZoomVideo.checkSystemRequirements();
  if (!(videoSupported && audioSupported)) throw new Error('Browser not compatible');

  // Step 2: Initialize
  const { language, dependentAssets, options } = config;
  await client.init(language, dependentAssets, options);

  console.log('SDK initialized successfully');
  return client;
}

/**
 * Join a session, fetch the media stream, and register event listeners.
 * @param {string} topic - Session name (must match JWT tpc)
 * @param {string} signature - Video SDK JWT from server
 * @param {string} userName - Display name
 * @param {string} password - Optional session password
 * @returns {Promise<object>} `{ client, stream, currentUser }`
 * @throws Rethrows any failure after passing it to handleJoinError()
 */
async function joinSession(topic, signature, userName, password = '') {
  const connect = async () => {
    // Step 3: Join session
    await client.join(topic, signature, userName, password);

    // Step 4: Get stream (ONLY AFTER JOIN!)
    stream = client.getMediaStream();

    // Step 5: Set up event listeners
    setupEventListeners();

    // Step 6: Get current user info
    const me = client.getCurrentUserInfo();
    const { displayName, userId } = me;
    console.log('Joined as:', displayName, 'ID:', userId);

    return { client, stream, currentUser: me };
  };

  return connect().catch((failure) => {
    handleJoinError(failure);
    throw failure;
  });
}

/**
 * Set up all required event listeners on the module-level `client`.
 * Handlers read `stream` at event time and skip media work once cleanup() has cleared it.
 */
function setupEventListeners() {
  // Detach a user's video and remove the returned element(s) from the page
  const removeVideo = async (userId) => {
    if (!stream) return;  // session already closed
    const detached = await stream.detachVideo(userId);
    const elements = Array.isArray(detached) ? detached : [detached];
    elements.forEach(element => element?.remove?.());
  };
  
  // Connection state changes
  client.on('connection-change', (payload) => {
    console.log('Connection state:', payload.state);
    
    if (payload.state === 'Closed') {
      console.log('Disconnected. Reason:', payload.reason);
      cleanup();
    }
    
    if (payload.state === 'Reconnecting') {
      console.log('Reconnecting...', payload.reason);
    }
  });
  
  // New participant joined
  client.on('user-added', (payload) => {
    console.log('User(s) joined:', payload.map(u => u.displayName));
    // Create UI containers for new users
  });
  
  // Participant left
  client.on('user-removed', (payload) => {
    console.log('User(s) left:', payload.map(u => u.displayName));
    // Clean up UI for users
    payload.forEach(user => {
      removeVideo(user.userId).catch(error => {
        console.error(`Failed to detach video for user ${user.userId}:`, error);
      });
    });
  });
  
  // Participant updated (name, mute, etc.)
  client.on('user-updated', (payload) => {
    console.log('User(s) updated:', payload);
    // Update UI state
  });
  
  // Peer video state change (CRITICAL for rendering)
  client.on('peer-video-state-change', async (payload) => {
    const { action, userId } = payload;
    console.log(`User ${userId} video: ${action}`);
    
    if (!stream) return;  // session already closed
    
    // Catch here so a failed attach/detach does not become an unhandled rejection
    try {
      if (action === 'Start') {
        const element = await stream.attachVideo(userId, VideoQuality.Video_360P);
        document.getElementById(`video-${userId}`)?.appendChild(element);
      } else {
        await removeVideo(userId);
      }
    } catch (error) {
      console.error(`Failed to update video for user ${userId}:`, error);
    }
  });
  
  // Audio changes
  client.on('current-audio-change', (payload) => {
    console.log('Audio change:', payload.action, payload.type);
  });
  
  // Active speaker
  client.on('active-speaker', (payload) => {
    if (payload.length > 0) {
      console.log('Active speaker:', payload[0].userId);
    }
  });
}

/**
 * Start local video, then local audio, then render participants already in the session.
 * A video or audio failure is logged and does not stop the remaining steps.
 */
async function startMedia() {
  // Turn on the camera and attach the self view to #my-video
  const startSelfVideo = async () => {
    await stream.startVideo();
    console.log('Video started');

    const { userId: selfId } = client.getCurrentUserInfo();
    const selfView = await stream.attachVideo(selfId, VideoQuality.Video_360P);
    const container = document.getElementById('my-video');
    if (container) container.appendChild(selfView);
  };

  // Start the local audio
  const startSelfAudio = async () => {
    await stream.startAudio();
    console.log('Audio started');
  };

  await startSelfVideo().catch((err) => console.error('Failed to start video:', err));
  await startSelfAudio().catch((err) => console.error('Failed to start audio:', err));

  // Render existing participants (for mid-session join)
  await renderExistingParticipants();
}

/**
 * Render videos of participants who joined before us.
 * Each video is appended to the element with id `video-<userId>`, if present.
 * A failure for one participant is logged and does not block the others.
 */
async function renderExistingParticipants() {
  // Small delay to ensure all participants are loaded
  await new Promise(resolve => setTimeout(resolve, 500));
  
  // cleanup() may have cleared the stream while we were waiting
  if (!stream) return;
  
  const users = client.getAllUser();
  const currentUserId = client.getCurrentUserInfo().userId;
  
  for (const user of users) {
    if (!user.bVideoOn || user.userId === currentUserId) continue;
    
    try {
      const element = await stream.attachVideo(user.userId, VideoQuality.Video_360P);
      document.getElementById(`video-${user.userId}`)?.appendChild(element);
    } catch (error) {
      console.error(`Failed to render video for user ${user.userId}:`, error);
    }
  }
}

/**
 * Handle join errors
 */
function handleJoinError(error) {
  console.error('Join error:', error);
  
  const errorMessage = error.reason || error.message || 'Unknown error';
  
  if (errorMessage.includes('signature')) {
    console.error('Invalid signature - regenerate JWT');
  } else if (errorMessage.includes('Session')) {
    console.error('Session not found - host may not have started');
  } else if (errorMessage.includes('password')) {
    console.error('Invalid password');
  } else if (errorMessage.includes('Permission')) {
    console.error('Permission denied - check camera/mic access');
  }
}

/**
 * Leave the session and release local state. Errors are logged, not rethrown.
 * @param {boolean} end - If true, ends session for all (host only)
 */
async function leaveSession(end = false) {
  const leaveAndCleanUp = async () => {
    await client.leave(end);
    if (end) {
      console.log('Session ended');
    } else {
      console.log('Left session');
    }
    cleanup();
  };

  await leaveAndCleanUp().catch((err) => console.error('Leave error:', err));
}

/**
 * Clean up resources: drop the stream reference and clear the self view.
 * Safe to call twice (both leaveSession() and the 'Closed' handler call it).
 */
function cleanup() {
  stream = null;
  
  // Remove the video element that startMedia() appended to #my-video
  const selfView = document.getElementById('my-video');
  if (selfView) selfView.textContent = '';
  
  // Remove event listeners, clear remaining UI, etc.
}

// Usage: initialize, join, then start media
async function main() {
  const topic = 'my-session-topic';
  const jwt = 'YOUR_JWT_TOKEN';
  const displayName = 'User Name';

  await initializeSDK();
  const session = await joinSession(topic, jwt, displayName);
  await startMedia();

  console.log('Ready! User:', session.currentUser.displayName);
}

main().catch((err) => console.error(err));
```

## CDN Version

```html
<!DOCTYPE html>
<html>
<head>
  <title>Zoom Video SDK</title>
  <!-- Some environments/ad blockers may block source.zoom.us. Allowlist or use a permitted fallback strategy. -->
  <script src="js/zoom-video-sdk.min.js"></script>
</head>
<body>
  <div id="my-video"></div>
  <div id="participants"></div>
  
  <script>
    // CDN exports as WebVideoSDK.default
    const ZoomVideo = WebVideoSDK.default;
    
    const client = ZoomVideo.createClient();
    let stream;
    
    // Initialize, join, then fetch the media stream (only after join completes)
    async function init() {
      await client.init('en-US', 'Global', { patchJsMedia: true });
      await client.join('topic', 'JWT', 'User');
      stream = client.getMediaStream();
      
      // Set up events and start media
      // ... (same as NPM version)
    }
    
    // Log init/join failures instead of leaving the rejection unhandled
    init().catch(console.error);
  </script>
</body>
</html>
```

## React Example

```typescript
import React, { useEffect, useRef, useState } from 'react';
import ZoomVideo, { VideoClient, Stream, VideoQuality } from '@zoom/videosdk';

/** Values passed to `client.join()`: session name, Video SDK JWT, and display name. */
type Props = Record<'topic' | 'signature' | 'userName', string>;

/**
 * Initializes the SDK, joins the session, and renders local and remote video
 * into a single container. The client is destroyed on unmount.
 */
export const VideoSession: React.FC<Props> = ({ topic, signature, userName }) => {
  const [client, setClient] = useState<typeof VideoClient | null>(null);
  const [stream, setStream] = useState<typeof Stream | null>(null);
  const [isJoined, setIsJoined] = useState(false);
  const isJoiningRef = useRef(false);
  const videoContainerRef = useRef<HTMLDivElement>(null);
  
  // Initialize SDK
  useEffect(() => {
    let cancelled = false;
    
    const init = async () => {
      const zmClient = ZoomVideo.createClient();
      await zmClient.init('en-US', 'Global', { patchJsMedia: true });
      // Do not store a client that the cleanup below has already destroyed
      if (!cancelled) setClient(zmClient);
    };
    init().catch((error: unknown) => console.error('Failed to initialize SDK:', error));
    
    return () => {
      cancelled = true;
      ZoomVideo.destroyClient();
    };
  }, []);
  
  // Join session
  useEffect(() => {
    // isJoined stays false until join() resolves, so the ref blocks a second join in flight
    if (!client || isJoined || isJoiningRef.current) return;
    isJoiningRef.current = true;
    
    const join = async () => {
      try {
        await client.join(topic, signature, userName);
        setStream(client.getMediaStream());
        setIsJoined(true);
      } finally {
        isJoiningRef.current = false;
      }
    };
    join().catch((error: unknown) => console.error('Failed to join session:', error));
  }, [client, topic, signature, userName, isJoined]);
  
  // Set up event listeners and render participants who joined before us
  useEffect(() => {
    if (!client || !stream) return;
    
    const showVideo = async (userId: number) => {
      const element = await stream.attachVideo(userId, VideoQuality.Video_360P);
      if (element instanceof HTMLElement) {
        videoContainerRef.current?.appendChild(element);
      }
    };
    
    const hideVideo = async (userId: number) => {
      const detached = await stream.detachVideo(userId);
      const elements = Array.isArray(detached) ? detached : [detached];
      for (const element of elements) {
        if (element instanceof HTMLElement) element.remove();
      }
    };
    
    const handleVideoChange = async (payload: { action: string; userId: number }) => {
      const { action, userId } = payload;
      try {
        await (action === 'Start' ? showVideo(userId) : hideVideo(userId));
      } catch (error: unknown) {
        console.error(`Failed to update video for user ${userId}:`, error);
      }
    };
    
    client.on('peer-video-state-change', handleVideoChange);
    
    // Mid-session join: attach videos that were already on
    const currentUserId = client.getCurrentUserInfo().userId;
    for (const user of client.getAllUser()) {
      if (user.bVideoOn && user.userId !== currentUserId) {
        void handleVideoChange({ action: 'Start', userId: user.userId });
      }
    }
    
    return () => {
      client.off('peer-video-state-change', handleVideoChange);
    };
  }, [client, stream]);
  
  // Start own video
  useEffect(() => {
    if (!client || !stream) return;
    
    const startVideo = async () => {
      await stream.startVideo();
      const currentUser = client.getCurrentUserInfo();
      const element = await stream.attachVideo(currentUser.userId, VideoQuality.Video_360P);
      if (element instanceof HTMLElement) {
        videoContainerRef.current?.appendChild(element);
      }
    };
    startVideo().catch((error: unknown) => console.error('Failed to start video:', error));
  }, [stream, client]);
  
  return (
    <div>
      <div ref={videoContainerRef} className="video-container" />
      <button onClick={() => client?.leave()}>Leave</button>
    </div>
  );
};
```

## Key Points

1. **Lifecycle order**: `createClient() → init() → join() → getMediaStream()`
2. **Stream timing**: ONLY call `getMediaStream()` after `join()` completes
3. **Event-driven**: Set up event listeners to handle participant video
4. **Mid-session join**: Manually render the videos of participants already in the session (iterate over `getAllUser()` and attach those with `bVideoOn`)
5. **Error handling**: Catch `join()` failures and report the likely cause (signature, password, permissions, or missing session)

## Related Documentation

- [Video Rendering](video-rendering.md) - attachVideo patterns
- [Event Handling](event-handling.md) - Required events
- [Common Issues](../troubleshooting/common-issues.md) - Troubleshooting
