# Live Transcription

This guide shows how to implement live transcription with the Zoom Video SDK for Web.

## Prerequisites

- Live transcription must be enabled on your Zoom account
- The live transcription feature must be available in the session

## Getting the Transcription Client

```javascript
// `client` is your Video SDK client; call this only after joining the session
const transcriptionClient = client.getLiveTranscriptionClient();
```
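
One way to enforce that ordering is to wrap both steps in a single function. This is a minimal sketch: `joinAndGetTranscriptionClient` is a hypothetical helper, and it assumes `client` is already initialized and that `client.join(topic, token, userName)` resolves once the session is joined.

```javascript
// Hypothetical helper: join first, then retrieve the transcription client
async function joinAndGetTranscriptionClient(client, { topic, token, userName }) {
  // Assumption: join() resolves only after the session has been joined
  await client.join(topic, token, userName);
  return client.getLiveTranscriptionClient();
}
```

If `join()` rejects, the error reaches the caller and the transcription client is never requested.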

## Basic Operations

### Start Live Transcription

```javascript
try {
  await transcriptionClient.startLiveTranscription();
  console.log('Live transcription started');
} catch (error) {
  console.error('Failed to start transcription:', error);
}
```
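
When the call is wired to a button, a double click can send overlapping start requests. The sketch below shares one in-flight promise between callers; `createSingleFlightStart` is a hypothetical helper, not part of the SDK.

```javascript
// Hypothetical helper: collapse overlapping start requests into one SDK call
function createSingleFlightStart(transcriptionClient) {
  let pending = null;

  return function start() {
    if (!pending) {
      pending = Promise.resolve()
        .then(() => transcriptionClient.startLiveTranscription())
        .finally(() => {
          // Clear on success or failure so a later click can try again
          pending = null;
        });
    }
    return pending;
  };
}
```

Create it once with `const start = createSingleFlightStart(transcriptionClient)` and call `await start()` inside the same `try`/`catch`.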

### Check Transcription Status

```javascript
const status = transcriptionClient.getLiveTranscriptionStatus();

console.log('Transcription enabled:', status.isLiveTranscriptionEnabled);
console.log('Caption language:', status.captionLanguage);
console.log('Translation settings:', status.translatedSetting);
```

### Set Speaking Language

```javascript
import { LiveTranscriptionLanguage } from '@zoom/videosdk';

// Set the language you're speaking
await transcriptionClient.setSpeakingLanguage(
  LiveTranscriptionLanguage.English
);
```

### Set Translation Language

```javascript
import { LiveTranscriptionLanguage } from '@zoom/videosdk';

// Translate transcriptions into another language
await transcriptionClient.setTranslationLanguage(
  LiveTranscriptionLanguage.Spanish
);

// Disable translation by calling the method with no argument
await transcriptionClient.setTranslationLanguage();
```
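
A settings dialog usually applies both languages together. This sketch uses a hypothetical `configureLanguages` helper and assumes your app wants translation off when no target is chosen or when the target matches the speaking language.

```javascript
// Hypothetical helper: apply the speaking and translation languages together
async function configureLanguages(transcriptionClient, speaking, translateTo) {
  await transcriptionClient.setSpeakingLanguage(speaking);

  if (translateTo && translateTo !== speaking) {
    await transcriptionClient.setTranslationLanguage(translateTo);
  } else {
    // Assumed app policy: nothing to translate into, so disable translation
    await transcriptionClient.setTranslationLanguage();
  }
}
```

For example, `configureLanguages(transcriptionClient, LiveTranscriptionLanguage.English, LiveTranscriptionLanguage.Spanish)` requests Spanish translation, and omitting the last argument turns translation off.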

## Receiving Transcription Messages

```javascript
// Listen for transcription text
client.on('caption-message', (payload) => {
  const {
    msgId,       // Message ID
    text,        // Transcribed text
    userId,      // Speaker's user ID
    displayName, // Speaker's display name
    source,      // 'caption' or 'translation'
    language,    // Language code
    done,        // true = final, false = interim
    timestamp,   // Unix timestamp
  } = payload;

  if (done) {
    // Final transcription - display permanently
    addFinalTranscription(displayName, text);
  } else {
    // Interim result - update in place
    updateInterimTranscription(displayName, text);
  }
});
```
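
The update-in-place behavior can also be expressed as a pure function over a list of captions. This is a sketch with a hypothetical `applyCaption` helper. It tracks interim results by speaker and source, like the manager and React examples below.

```javascript
// Hypothetical helper: return a new caption list with the payload applied
function applyCaption(captions, payload) {
  const { userId, source, displayName, text, done, timestamp } = payload;

  // Track interim results by speaker and source
  const key = `${userId}-${source}`;
  const entry = { key, displayName, text, timestamp, isFinal: Boolean(done) };
  const index = captions.findIndex(
    (caption) => caption.key === key && !caption.isFinal
  );

  // No interim entry for this speaker and source: append it
  if (index === -1) {
    return [...captions, entry];
  }

  return captions.map((caption, i) => (i === index ? entry : caption));
}
```

Inside the listener, call `captions = applyCaption(captions, payload)` and re-render. Including `source` in the key keeps a translation from replacing the original text.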

## Transcription Events

### Caption Status Changes

```javascript
client.on('caption-status', (payload) => {
  const {
    autoCaption,        // Auto-captioning enabled
    language,           // Caption language name
    lang,               // Language code
    sessionLanguage,    // Session's transcription language
    translationStarted, // Translation active
  } = payload;

  console.log('Caption status:', payload);
});
```

### Captions Enabled/Disabled

```javascript
// showCaptionUI and hideCaptionUI are your own UI helpers
client.on('caption-enable', (isEnabled) => {
  if (isEnabled) {
    showCaptionUI();
  } else {
    hideCaptionUI();
  }
});
```

### Caption Language Locked

```javascript
// disableLanguageSelector and enableLanguageSelector are your own UI helpers
client.on('caption-language-lock', (isLocked) => {
  if (isLocked) {
    // Host has locked the transcription language
    disableLanguageSelector();
  } else {
    enableLanguageSelector();
  }
});
```

### Host Disabled Captions

```javascript
client.on('caption-host-disable', (isDisabled) => {
  if (isDisabled) {
    console.log('Host has disabled captions');
    hideCaptionUI(); // Your own UI helper
  }
});
```
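
The three boolean events affect the same controls, so handling them independently can leave the UI inconsistent. A minimal sketch that folds them into one state object follows. All names in it are hypothetical, and the rule that a host disable overrides everything else is an assumed app policy.

```javascript
// Hypothetical state shape for the three boolean caption events
const initialCaptionState = {
  enabled: false,
  languageLocked: false,
  hostDisabled: false,
};

// Return a new state with the flag for the given event updated
function reduceCaptionState(state, eventName, value) {
  switch (eventName) {
    case 'caption-enable':
      return { ...state, enabled: value };
    case 'caption-language-lock':
      return { ...state, languageLocked: value };
    case 'caption-host-disable':
      return { ...state, hostDisabled: value };
    default:
      return state;
  }
}

// Assumed app policy: a host disable hides captions and the language selector
function deriveCaptionUi(state) {
  const showCaptions = state.enabled && !state.hostDisabled;
  return {
    showCaptions,
    canChangeLanguage: showCaptions && !state.languageLocked,
  };
}
```

Each listener then calls `reduceCaptionState` with its event name and renders from `deriveCaptionUi`. This also restores the controls when the host re-enables captions.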

## Get Transcription History

```javascript
// Get full transcription history
const history = transcriptionClient.getFullTranscriptionHistory();

// May return Promise for large histories (100,000+ records)
if (history instanceof Promise) {
  const records = await history;
  displayHistory(records);
} else {
  displayHistory(history);
}

// Get latest transcription
const latest = transcriptionClient.getLatestTranscription();
console.log('Latest:', latest);

// Get latest translation
const latestTranslation = transcriptionClient.getLatestTranslation();
console.log('Latest translation:', latestTranslation);
```
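
Rendering a history of that size in one pass can block the page. The sketch below renders it in slices and yields between them. `displayHistoryInBatches`, `renderBatch`, and the batch size of 500 are illustrative, and it assumes the history resolves to an array.

```javascript
// Hypothetical helper: render the history in slices to keep the page responsive
async function displayHistoryInBatches(
  transcriptionClient,
  renderBatch,     // Your own callback; receives one slice of records
  batchSize = 500  // Illustrative value
) {
  // Assumption: the history is an array (or a Promise that resolves to one)
  const records = await transcriptionClient.getFullTranscriptionHistory();

  for (let start = 0; start < records.length; start += batchSize) {
    renderBatch(records.slice(start, start + batchSize));
    // Yield to the event loop before rendering the next slice
    await new Promise((resolve) => setTimeout(resolve, 0));
  }

  return records.length;
}
```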

## Get Current Languages

```javascript
// Get current transcription language
const transcriptionLang = transcriptionClient.getCurrentTranscriptionLanguage();
console.log('Transcription language:', transcriptionLang);

// Get current translation language
const translationLang = transcriptionClient.getCurrentTranslationLanguage();
console.log('Translation language:', translationLang);
```

## Host Controls

### Lock Transcription Language

```javascript
// Host can lock the transcription language
await transcriptionClient.lockTranscriptionLanguage(true);  // Lock
await transcriptionClient.lockTranscriptionLanguage(false); // Unlock
```

### Disable Captions

```javascript
// Host can disable captions for everyone
await transcriptionClient.disableCaptions(true);  // Disable
await transcriptionClient.disableCaptions(false); // Enable
```
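
Because both calls are host controls, it can help to check the role before making them. This sketch uses a hypothetical `applyHostCaptionPolicy` helper and assumes `client.isHost()` returns a boolean for the current user.

```javascript
// Hypothetical helper: apply only the settings provided, and only as host
async function applyHostCaptionPolicy(client, { lockLanguage, disableCaptions } = {}) {
  // Assumption: isHost() reports whether the current user is the host
  if (!client.isHost()) {
    return false;
  }

  const transcriptionClient = client.getLiveTranscriptionClient();

  if (typeof lockLanguage === 'boolean') {
    await transcriptionClient.lockTranscriptionLanguage(lockLanguage);
  }
  if (typeof disableCaptions === 'boolean') {
    await transcriptionClient.disableCaptions(disableCaptions);
  }
  return true;
}
```

For example, `applyHostCaptionPolicy(client, { lockLanguage: true })` locks the language and leaves the caption setting untouched.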

## Complete Transcription Manager

```javascript
import { LiveTranscriptionLanguage } from '@zoom/videosdk';

class TranscriptionManager {
  constructor(client) {
    this.client = client;
    this.transcriptionClient = null;
    this.transcriptions = [];
    this.interimMap = new Map(); // Interim results keyed by speaker and source
    this.onTranscriptionUpdate = null;
    this.onStatusChange = null;
  }

  init() {
    this.transcriptionClient = this.client.getLiveTranscriptionClient();
    this.setupEventListeners();
  }

  setupEventListeners() {
    // Transcription messages
    this.client.on('caption-message', (payload) => {
      this.handleCaptionMessage(payload);
    });

    // Status changes
    this.client.on('caption-status', (payload) => {
      if (this.onStatusChange) {
        this.onStatusChange(payload);
      }
    });

    // Captions enabled/disabled
    this.client.on('caption-enable', (isEnabled) => {
      if (this.onStatusChange) {
        this.onStatusChange({ enabled: isEnabled });
      }
    });
  }

  handleCaptionMessage(payload) {
    const { userId, displayName, text, done, source, timestamp } = payload;
    const key = `${userId}-${source}`;

    if (done) {
      // Final result - move from interim to final
      this.interimMap.delete(key);
      this.transcriptions.push({
        userId,
        displayName,
        text,
        source,
        timestamp,
        isFinal: true,
      });
    } else {
      // Interim result - update in place
      this.interimMap.set(key, {
        userId,
        displayName,
        text,
        source,
        timestamp,
        isFinal: false,
      });
    }

    if (this.onTranscriptionUpdate) {
      this.onTranscriptionUpdate(this.getAllTranscriptions());
    }
  }

  getAllTranscriptions() {
    // Combine final transcriptions with current interim results
    const interim = Array.from(this.interimMap.values());
    return [...this.transcriptions, ...interim];
  }

  async start() {
    await this.transcriptionClient.startLiveTranscription();
  }

  async setSpeakingLanguage(language) {
    await this.transcriptionClient.setSpeakingLanguage(language);
  }

  async setTranslationLanguage(language) {
    await this.transcriptionClient.setTranslationLanguage(language);
  }

  async disableTranslation() {
    await this.transcriptionClient.setTranslationLanguage();
  }

  getStatus() {
    return this.transcriptionClient.getLiveTranscriptionStatus();
  }

  async getHistory() {
    const history = this.transcriptionClient.getFullTranscriptionHistory();
    if (history instanceof Promise) {
      return await history;
    }
    return history;
  }
}

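// Usage (after joining the session)
const transcriptionManager = new TranscriptionManager(client);
transcriptionManager.init();

transcriptionManager.onTranscriptionUpdate = (transcriptions) => {
  renderTranscriptions(transcriptions); // Your own UI helper
};

// Start transcription
document.getElementById('start-captions').onclick = async () => {
  try {
    await transcriptionManager.start();
  } catch (error) {
    console.error('Failed to start transcription:', error);
  }
};

// Change language (option values must be LiveTranscriptionLanguage values)
document.getElementById('language-select').onchange = async (e) => {
  try {
    await transcriptionManager.setSpeakingLanguage(e.target.value);
  } catch (error) {
    console.error('Failed to set speaking language:', error);
  }
};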
```
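
The manager registers anonymous listeners and never removes them, so calling `init()` twice on the same client would likely deliver each caption twice. A minimal sketch of a teardown pattern, using a hypothetical `subscribeAll` helper built on `client.on` and `client.off`:

```javascript
// Hypothetical helper: register several listeners and return a cleanup function
function subscribeAll(client, handlers) {
  const entries = Object.entries(handlers);

  entries.forEach(([eventName, handler]) => client.on(eventName, handler));

  return function unsubscribeAll() {
    // Pass off() the same function references that were passed to on()
    entries.forEach(([eventName, handler]) => client.off(eventName, handler));
  };
}
```

`setupEventListeners()` could store the returned function on the instance and call it when the user leaves the session.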

## React Component

```tsx
import React, { useState, useEffect, useRef } from 'react';
import { VideoClient, LiveTranscriptionLanguage } from '@zoom/videosdk';

interface TranscriptionEntry {
  displayName: string;
  text: string;
  timestamp: number;
  isFinal: boolean;
  source: string;
}

interface TranscriptionProps {
  client: typeof VideoClient;
  isHost: boolean; // Unused here; available for host-only controls
}

export const LiveTranscription: React.FC<TranscriptionProps> = ({
  client,
  isHost,
}) => {
  const [transcriptions, setTranscriptions] = useState<TranscriptionEntry[]>([]);
  const [interimMap] = useState(new Map<string, TranscriptionEntry>());
  const [isEnabled, setIsEnabled] = useState(false);
  const [speakingLanguage, setSpeakingLanguage] = useState<string>('');
  const containerRef = useRef<HTMLDivElement>(null);
  
  const transcriptionClient = client.getLiveTranscriptionClient();

  useEffect(() => {
    // Get initial status
    const status = transcriptionClient.getLiveTranscriptionStatus();
    setIsEnabled(status.isLiveTranscriptionEnabled);

    // Handle caption messages
    const handleCaption = (payload: any) => {
      const { userId, displayName, text, done, source, timestamp } = payload;
      const key = `${userId}-${source}`;

      if (done) {
        interimMap.delete(key);
        setTranscriptions(prev => [...prev, {
          displayName,
          text,
          timestamp,
          isFinal: true,
          source,
        }]);
      } else {
        interimMap.set(key, {
          displayName,
          text,
          timestamp,
          isFinal: false,
          source,
        });
        // Mutating the Map does not trigger a render, so pass a new array
        setTranscriptions(prev => [...prev]);
      }
    };

    const handleEnable = (enabled: boolean) => {
      setIsEnabled(enabled);
    };

    client.on('caption-message', handleCaption);
    client.on('caption-enable', handleEnable);

    return () => {
      client.off('caption-message', handleCaption);
      client.off('caption-enable', handleEnable);
    };
  }, [client, transcriptionClient, interimMap]);

  // Auto-scroll
  useEffect(() => {
    if (containerRef.current) {
      containerRef.current.scrollTop = containerRef.current.scrollHeight;
    }
  }, [transcriptions]);

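  const startTranscription = async () => {
    try {
      await transcriptionClient.startLiveTranscription();
    } catch (error) {
      console.error('Failed to start transcription:', error);
    }
  };

  const handleLanguageChange = async (e: React.ChangeEvent<HTMLSelectElement>) => {
    if (!e.target.value) return; // Ignore the "Select Language" placeholder
    const language = e.target.value as LiveTranscriptionLanguage;
    try {
      await transcriptionClient.setSpeakingLanguage(language);
      setSpeakingLanguage(language); // Update the UI only after the SDK accepts it
    } catch (error) {
      console.error('Failed to set speaking language:', error);
    }
  };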

  // Combine final and interim transcriptions for display
  const allTranscriptions = [
    ...transcriptions,
    ...Array.from(interimMap.values()),
  ].sort((a, b) => a.timestamp - b.timestamp);

  return (
    <div className="transcription-panel">
      <div className="transcription-header">
        <h3>Live Transcription</h3>
        
        {!isEnabled && (
          <button onClick={startTranscription}>
            Enable Captions
          </button>
        )}

        <select value={speakingLanguage} onChange={handleLanguageChange}>
          <option value="">Select Language</option>
          <option value={LiveTranscriptionLanguage.English}>English</option>
          <option value={LiveTranscriptionLanguage.Spanish}>Spanish</option>
          <option value={LiveTranscriptionLanguage.French}>French</option>
          <option value={LiveTranscriptionLanguage.German}>German</option>
          <option value={LiveTranscriptionLanguage.Chinese}>Chinese</option>
          <option value={LiveTranscriptionLanguage.Japanese}>Japanese</option>
        </select>
      </div>

      <div className="transcription-content" ref={containerRef}>
        {allTranscriptions.map((entry, index) => (
          <div 
            key={`${entry.timestamp}-${index}`}
            className={`transcription-entry ${entry.isFinal ? 'final' : 'interim'}`}
          >
            <span className="speaker">{entry.displayName}:</span>
            <span className="text">{entry.text}</span>
          </div>
        ))}
      </div>

      {/* Requires styled-jsx (built into Next.js); otherwise move these rules to a CSS file */}
      <style jsx>{`
        .transcription-panel {
          display: flex;
          flex-direction: column;
          height: 300px;
          border: 1px solid #ddd;
          border-radius: 8px;
        }
        .transcription-header {
          padding: 10px;
          border-bottom: 1px solid #ddd;
          display: flex;
          align-items: center;
          gap: 10px;
        }
        .transcription-content {
          flex: 1;
          overflow-y: auto;
          padding: 10px;
        }
        .transcription-entry {
          margin-bottom: 8px;
        }
        .transcription-entry.interim {
          color: #888;
          font-style: italic;
        }
        .speaker {
          font-weight: bold;
          margin-right: 5px;
        }
      `}</style>
    </div>
  );
};
```
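
The auto-scroll effect jumps to the bottom on every update, even while the user is reading earlier captions. One possible refinement is sketched below with a hypothetical `createStickyScroll` helper and an illustrative 40 px threshold. It scrolls only if the user was already near the bottom.

```javascript
// Hypothetical helper: follow new captions only while the user is at the bottom
function createStickyScroll(threshold = 40) { // Illustrative threshold in pixels
  let pinned = true;

  return {
    // Call from the container's scroll handler to record the user's position
    onScroll(el) {
      pinned = el.scrollHeight - el.scrollTop - el.clientHeight <= threshold;
    },
    // Call after new captions render
    onContentChange(el) {
      if (pinned) {
        el.scrollTop = el.scrollHeight;
      }
    },
  };
}
```

In the component, you could keep the helper in a `useRef`, call `onScroll` from the container's `onScroll` prop, and call `onContentChange` from the auto-scroll effect. The position is recorded on scroll because newly rendered captions have already increased `scrollHeight` by the time the effect runs.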

## Available Languages

```typescript
// Members of the LiveTranscriptionLanguage enum exported by @zoom/videosdk
LiveTranscriptionLanguage.English
LiveTranscriptionLanguage.Spanish
LiveTranscriptionLanguage.French
LiveTranscriptionLanguage.German
LiveTranscriptionLanguage.Italian
LiveTranscriptionLanguage.Portuguese
LiveTranscriptionLanguage.Russian
LiveTranscriptionLanguage.Chinese
LiveTranscriptionLanguage.Japanese
LiveTranscriptionLanguage.Korean
// ... and more
```
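
Since this list is partial, a language selector can be generated from the enum instead of hard-coded. The sketch below uses a hypothetical `buildLanguageOptions` helper and assumes the enum is a plain object at runtime.

```javascript
// Hypothetical helper: turn an enum object into sorted { label, value } options
function buildLanguageOptions(languageEnum) {
  // Assumption: the enum is a plain object whose keys are member names
  return Object.entries(languageEnum)
    // Skip the numeric reverse-mapping keys that numeric TypeScript enums add
    .filter(([name]) => Number.isNaN(Number(name)))
    .map(([name, value]) => ({
      // Split PascalCase member names into separate words
      label: name.replace(/([a-z])([A-Z])/g, '$1 $2'),
      value,
    }))
    .sort((a, b) => a.label.localeCompare(b.label));
}
```

Pass it the imported enum, as in `buildLanguageOptions(LiveTranscriptionLanguage)`, and render one `<option>` per entry.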

## Key Points

1. **Interim vs. final** - `done=false` marks interim text that may still change; `done=true` marks final text
2. **Start transcription** - Call `startLiveTranscription()` after joining the session
3. **Set speaking language** - Call `setSpeakingLanguage()` with the language you're speaking
4. **Translation is optional** - Call `setTranslationLanguage()` with a target language to enable it, or with no argument to disable it
5. **Handle large histories** - `getFullTranscriptionHistory()` may return a Promise, so `await` the result

## Key Events

| Event | When | Payload |
|-------|------|---------|
| `caption-message` | Transcription text received | Message ID, text, speaker, source, language, `done` flag, timestamp |
| `caption-status` | Caption status changes | Auto-caption flag, languages, translation state |
| `caption-enable` | Captions enabled/disabled | Boolean |
| `caption-language-lock` | Language locked by host | Boolean |
| `caption-host-disable` | Host disabled captions | Boolean |

## Related Documentation

- [Event Handling](event-handling.md) - Transcription events
- [API Reference](../references/web-reference.md) - Full LiveTranscriptionClient API
