# Video Rendering

Complete guide to rendering video using `attachVideo()` in the Zoom Video SDK for Web.

## Critical Rule

**NEVER use `renderVideo()` - it's deprecated. Always use `attachVideo()`.**

## VideoQuality Enum

```typescript
import { VideoQuality } from '@zoom/videosdk';

// Available quality levels (value = numeric enum)
VideoQuality.Video_90P   // 0 - Thumbnail
VideoQuality.Video_180P  // 1 - Low quality
VideoQuality.Video_360P  // 2 - Standard (recommended default)
VideoQuality.Video_720P  // 3 - HD
VideoQuality.Video_1080P // 4 - Full HD (requires webrtc mode)
```

## Basic Video Rendering

### Start and Render Own Video

```javascript
import ZoomVideo, { VideoQuality } from '@zoom/videosdk';

const client = ZoomVideo.createClient();
let stream;

async function startOwnVideo() {
  // Call only after client.join() has resolved
  stream = client.getMediaStream();
  
  // Step 1: Start capturing video
  await stream.startVideo();
  
  // Step 2: Get current user ID
  const currentUser = client.getCurrentUserInfo();
  
  // Step 3: Attach video to DOM
  const videoElement = await stream.attachVideo(
    currentUser.userId,
    VideoQuality.Video_360P
  );
  
  // Step 4: Add to container
  document.getElementById('my-video-container').appendChild(videoElement);
}
```

### Render Remote Participant Video

```javascript
// Listen for remote video state changes (assumes `stream` was set after joining)
client.on('peer-video-state-change', async (payload) => {
  const { action, userId } = payload;
  const container = document.getElementById(`video-${userId}`);
  
  try {
    if (action === 'Start') {
      // Nowhere to show the video yet, so don't attach an orphan element
      if (!container) return;
      
      // Remote user started video - render it in their container
      const element = await stream.attachVideo(userId, VideoQuality.Video_360P);
      container.appendChild(element);
    } else if (action === 'Stop') {
      // Remote user stopped video - release the stream
      await stream.detachVideo(userId);
      
      // Clean up DOM
      if (container) {
        container.innerHTML = '';
      }
    }
  } catch (error) {
    // Async event handlers have no caller to catch a rejection
    console.error(`Video ${action} failed for user ${userId}:`, error);
  }
});
```
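
The handler is async, so a quick `Start` then `Stop` from the same user can overlap: the detach may run while the attach is still pending. One way to avoid this is to queue operations per user. A minimal sketch; `createPerUserQueue`, `listenForRemoteVideo`, `showVideo`, and `hideVideo` are hypothetical names, not SDK APIs.

```javascript
// Hypothetical helper (not part of the SDK): runs async tasks one at a time per user
function createPerUserQueue() {
  const tails = new Map(); // userId -> promise for that user's last queued task

  return function enqueue(userId, task) {
    const previous = tails.get(userId) ?? Promise.resolve();
    const result = previous.then(task);
    // Swallow errors on the stored tail so one failure doesn't block later tasks
    tails.set(userId, result.catch(() => {}));
    return result;
  };
}

// showVideo/hideVideo are hypothetical callbacks wrapping attachVideo()/detachVideo()
function listenForRemoteVideo(client, showVideo, hideVideo) {
  const enqueue = createPerUserQueue();

  client.on('peer-video-state-change', ({ action, userId }) => {
    const task = action === 'Start' ? showVideo : hideVideo;
    enqueue(userId, () => task(userId)).catch(console.error);
  });
}
```

Queues are keyed by `userId`, so a slow attach for one participant does not delay the others.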

## Mid-Session Join: Rendering Existing Participants

When you join a session where participants already have video on, you won't receive `peer-video-state-change` events for those existing streams. Iterate over `getAllUser()` and attach each one manually.

```javascript
async function renderExistingParticipants() {
  // Give the participant list time to populate (500 ms is a heuristic, not a guarantee)
  await new Promise(resolve => setTimeout(resolve, 500));
  
  const participants = client.getAllUser();
  const currentUserId = client.getCurrentUserInfo().userId;
  
  for (const participant of participants) {
    // Skip self
    if (participant.userId === currentUserId) continue;
    
    // Check if they have video on
    if (participant.bVideoOn) {
      const element = await stream.attachVideo(
        participant.userId,
        VideoQuality.Video_360P
      );
      
      const container = document.getElementById(`video-${participant.userId}`);
      if (container) {
        container.appendChild(element);
      }
    }
  }
}

// Call after joining and starting your own video
await startOwnVideo();
await renderExistingParticipants();
```
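
A participant who starts video during this scan could be rendered twice: once by the scan and once by the `peer-video-state-change` handler. Routing both paths through one idempotent function avoids the duplicate. A minimal sketch; `createRenderer` and `getContainer` are hypothetical names.

```javascript
// Hypothetical helper (not part of the SDK): attaches each user's video at most once.
// getContainer is an assumed callback: userId -> DOM element, or null if none exists.
function createRenderer(stream, quality, getContainer) {
  const rendered = new Set();

  async function render(userId) {
    const container = getContainer(userId);
    if (!container || rendered.has(userId)) return false;

    // Mark before awaiting so a concurrent call for the same user is skipped
    rendered.add(userId);
    try {
      container.appendChild(await stream.attachVideo(userId, quality));
      return true;
    } catch (error) {
      rendered.delete(userId); // allow a later retry
      throw error;
    }
  }

  // Call after detaching so the user can be rendered again
  function forget(userId) {
    rendered.delete(userId);
  }

  return { render, forget };
}
```

Call `render(userId)` from both the scan and the `Start` branch, and `forget(userId)` from the `Stop` branch.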

## Quality Selection Strategy

```javascript
// Determine quality based on use case
function getQualityForLayout(totalParticipants, isSpotlight = false) {
  if (isSpotlight) {
    // Spotlighted/active speaker - highest quality
    return VideoQuality.Video_720P;
  }
  
  if (totalParticipants <= 4) {
    // Small meeting - good quality for all
    return VideoQuality.Video_360P;
  }
  
  if (totalParticipants <= 9) {
    // Medium meeting - balanced quality
    return VideoQuality.Video_180P;
  }
  
  // Large meeting - thumbnails
  return VideoQuality.Video_90P;
}

// Dynamic quality adjustment
async function updateVideoQualities() {
  const participants = client.getAllUser().filter(p => p.bVideoOn);
  const quality = getQualityForLayout(participants.length);
  
  for (const participant of participants) {
    // Re-attach with new quality
    await stream.detachVideo(participant.userId);
    const element = await stream.attachVideo(participant.userId, quality);
    
    const container = document.getElementById(`video-${participant.userId}`);
    if (container) {
      container.innerHTML = '';
      container.appendChild(element);
    }
  }
}
```
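
`updateVideoQualities()` re-attaches tiles even when their quality has not changed. Tracking the current quality per user limits the work to tiles that need it. A minimal sketch; `applyQualityChanges`, `current`, `desired`, and `getContainer` are hypothetical names.

```javascript
// Hypothetical helper (not part of the SDK).
// current and desired are Maps of userId -> VideoQuality value; current is updated in place.
// getContainer is an assumed callback: userId -> DOM element, or null if none exists.
async function applyQualityChanges(stream, current, desired, getContainer) {
  const changed = [];

  for (const [userId, quality] of desired) {
    const container = getContainer(userId);
    if (!container || current.get(userId) === quality) continue;

    // Use has(), not truthiness: Video_90P is 0
    if (current.has(userId)) {
      await stream.detachVideo(userId);
      current.delete(userId);
    }

    const element = await stream.attachVideo(userId, quality);
    container.replaceChildren(element);
    current.set(userId, quality);
    changed.push(userId);
  }

  return changed;
}
```

Because `desired` is per user, a spotlighted participant can get 720P while the rest stay at a lower level.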

## HD Video (720P/1080P)

To use HD video, enable WebRTC mode during initialization:

```javascript
await client.init('en-US', 'Global', {
  patchJsMedia: true,
  webrtc: true,  // Required for HD video
});

// Now you can use higher qualities
const element = await stream.attachVideo(userId, VideoQuality.Video_720P);

// Check if HD is supported on this device
if (stream.isSupportHDVideo()) {
  const hdElement = await stream.attachVideo(userId, VideoQuality.Video_1080P);
}
```
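
The quality passed to `attachVideo()` covers the receiving side. A minimal sketch of the sending side, using the `hd` capture option of `startVideo()`; `startCamera` is a hypothetical name.

```javascript
// Hypothetical helper: capture in HD only when the device reports support.
// startVideo({ hd: true }) starts video with HD quality (720p).
async function startCamera(stream) {
  const hd = stream.isSupportHDVideo();
  await stream.startVideo({ hd });
  return hd; // lets the caller choose a matching VideoQuality for the self view
}
```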

## Multiple Video Rendering

Check device capability for rendering multiple videos:

```javascript
// Check max renderable videos
const maxVideos = stream.getMaxRenderableVideos();
console.log('Can render up to', maxVideos, 'videos');

// Check if multiple video rendering is supported
if (stream.isSupportMultipleVideos()) {
  // Can render multiple participant videos
} else {
  // Limited to fewer simultaneous videos
  // Consider using active speaker mode
}
```
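
These two checks can drive which participants get a tile. A minimal sketch that puts the active speaker first and caps the list; `getVisibleParticipants` and `activeSpeakerId` are hypothetical names, and the single-tile fallback follows the active speaker mode suggested above.

```javascript
// Hypothetical helper (not part of the SDK).
// activeSpeakerId is assumed to be tracked by your app.
function getVisibleParticipants(client, stream, activeSpeakerId) {
  // Show a single tile (active speaker mode) when multiple videos are unsupported
  const limit = stream.isSupportMultipleVideos()
    ? stream.getMaxRenderableVideos()
    : 1;

  const withVideo = client.getAllUser().filter(p => p.bVideoOn);

  // Active speaker first, so they survive the cap
  const speaker = withVideo.filter(p => p.userId === activeSpeakerId);
  const others = withVideo.filter(p => p.userId !== activeSpeakerId);

  return [...speaker, ...others].slice(0, limit);
}
```

With a limit of one, this reduces to active speaker mode whenever the speaker has video on.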

## Detaching Video

```javascript
// Detach specific user's video
const elements = await stream.detachVideo(userId);

// elements can be a single element or array
if (Array.isArray(elements)) {
  elements.forEach(el => el.remove());
} else {
  elements.remove();
}

// Alternatively, detach only one specific element
const specificElement = document.querySelector(`#video-${userId} video-player`);
if (specificElement) {
  await stream.detachVideo(userId, specificElement);
  specificElement.remove();
}
```
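
The single-or-array return value is easier to handle in one place, which also makes it simple to tear down every tile (for example, before leaving the session). A minimal sketch; `detachAndRemove` and `detachAllVideos` are hypothetical names.

```javascript
// Hypothetical helper (not part of the SDK): detach, then remove whatever came back
async function detachAndRemove(stream, userId) {
  const detached = await stream.detachVideo(userId);
  // Normalize a single element, an array, or an empty result to an array
  const elements = [detached].flat().filter(Boolean);
  elements.forEach(el => el.remove());
  return elements.length;
}

// Hypothetical helper: detach everyone whose video is on
function detachAllVideos(client, stream) {
  const withVideo = client.getAllUser().filter(p => p.bVideoOn);
  // allSettled waits for every detach and reports each outcome instead of rejecting
  return Promise.allSettled(
    withVideo.map(p => detachAndRemove(stream, p.userId))
  );
}
```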

## Mirror Self Video

```javascript
// Mirror your own video (selfie mode)
await stream.mirrorVideo(true);

// Check current mirror state
const isMirrored = stream.isVideoMirrored();
```
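
The two calls combine into a toggle for a settings button. A minimal sketch; `toggleMirror` is a hypothetical name.

```javascript
// Hypothetical helper: flip the mirror state and return the new value
async function toggleMirror(stream) {
  const next = !stream.isVideoMirrored();
  await stream.mirrorVideo(next);
  return next;
}
```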

## Stop Video

```javascript
// Stop capturing video (turns off camera)
await stream.stopVideo();

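// The attached element stays in the DOM showing black/placeholder,
// so detach it and remove the returned element(s)
const currentUser = client.getCurrentUserInfo();
const detached = await stream.detachVideo(currentUser.userId);
[detached].flat().forEach(el => el.remove());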
```

## Complete React Component

```typescript
import React, { useEffect, useRef, useState } from 'react';
import ZoomVideo, { VideoClient, Stream, VideoQuality } from '@zoom/videosdk';

interface VideoTileProps {
  userId: number;
  stream: typeof Stream;
  quality?: VideoQuality;
}

export const VideoTile: React.FC<VideoTileProps> = ({ 
  userId, 
  stream, 
  quality = VideoQuality.Video_360P 
}) => {
  const containerRef = useRef<HTMLDivElement>(null);
  const [isAttached, setIsAttached] = useState(false);

  useEffect(() => {
    let mounted = true;

    const attachVideo = async () => {
      if (!containerRef.current || !stream) return;

      try {
        const element = await stream.attachVideo(userId, quality);
        if (mounted && containerRef.current) {
          containerRef.current.innerHTML = '';
          containerRef.current.appendChild(element);
          setIsAttached(true);
        }
      } catch (error) {
        console.error('Failed to attach video:', error);
      }
    };

    attachVideo();

    return () => {
      mounted = false;
      if (isAttached) {
        stream.detachVideo(userId).catch(console.error);
      }
    };
  }, [userId, stream, quality, isAttached]);

  return (
    <div 
      ref={containerRef} 
      className="video-tile"
      style={{ width: '100%', height: '100%', background: '#1a1a1a' }}
    />
  );
};

// Usage in parent component
export const VideoGrid: React.FC<{ client: typeof VideoClient; stream: typeof Stream }> = ({ 
  client, 
  stream 
}) => {
  const [participants, setParticipants] = useState<any[]>([]);

  useEffect(() => {
    // Initial load
    setParticipants(client.getAllUser().filter(p => p.bVideoOn));

    // Listen for changes
    const handleVideoChange = async (payload: { action: string; userId: number }) => {
      if (payload.action === 'Start') {
        setParticipants(prev => {
          const user = client.getUser(payload.userId);
          if (user && !prev.find(p => p.userId === payload.userId)) {
            return [...prev, user];
          }
          return prev;
        });
      } else {
        setParticipants(prev => prev.filter(p => p.userId !== payload.userId));
      }
    };

    client.on('peer-video-state-change', handleVideoChange);

    return () => {
      client.off('peer-video-state-change', handleVideoChange);
    };
  }, [client]);

  const quality = participants.length <= 4 
    ? VideoQuality.Video_360P 
    : VideoQuality.Video_180P;

  return (
    <div className="video-grid">
      {participants.map(p => (
        <VideoTile 
          key={p.userId} 
          userId={p.userId} 
          stream={stream} 
          quality={quality}
        />
      ))}
    </div>
  );
};
```

## Error Handling

```javascript
async function safeAttachVideo(userId, quality) {
  try {
    const element = await stream.attachVideo(userId, quality);
    return element;
  } catch (error) {
    console.error('attachVideo failed:', error);
    
    if (error.type === 'INVALID_OPERATION') {
      // User may have stopped video, or not in session
      console.log('User video not available');
    } else if (error.type === 'INTERNAL_ERROR') {
      // SDK internal error - may need to retry
      await new Promise(r => setTimeout(r, 1000));
      return stream.attachVideo(userId, quality);
    }
    
    return null;
  }
}
```
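
`safeAttachVideo()` retries once after a fixed delay. If more attempts are useful, bounded exponential backoff is one option. A minimal sketch; `attachWithRetry`, `maxAttempts`, and `baseDelayMs` are hypothetical names, and the default values are assumptions rather than SDK recommendations.

```javascript
// Hypothetical helper (not part of the SDK); defaults are illustrative assumptions
async function attachWithRetry(
  stream,
  userId,
  quality,
  { maxAttempts = 3, baseDelayMs = 500 } = {}
) {
  for (let attempt = 1; attempt <= maxAttempts; attempt++) {
    try {
      return await stream.attachVideo(userId, quality);
    } catch (error) {
      // Only INTERNAL_ERROR is treated as transient
      if (error.type !== 'INTERNAL_ERROR' || attempt === maxAttempts) {
        console.error(`attachVideo failed on attempt ${attempt}:`, error);
        return null;
      }
      // Double the wait after each failed attempt
      const delay = baseDelayMs * 2 ** (attempt - 1);
      await new Promise(r => setTimeout(r, delay));
    }
  }
  return null;
}
```

Errors such as `INVALID_OPERATION` return `null` immediately, since waiting is unlikely to help when the user has stopped video or left.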

## Key Points

1. **Use `attachVideo()`, NOT `renderVideo()`** - `renderVideo()` is deprecated
2. **Listen to `peer-video-state-change`** - Required for remote video
3. **Handle mid-session join** - Manually render existing participants
4. **Detach before re-attaching** - When changing quality
5. **Check device capabilities** - `getMaxRenderableVideos()`, `isSupportMultipleVideos()`
6. **Enable WebRTC for HD** - Required for 720P/1080P

## Related Documentation

- [Session Join](session-join-pattern.md) - Initial setup
- [Event Handling](event-handling.md) - All video events
- [Common Issues](../troubleshooting/common-issues.md) - Troubleshooting
