# Events Reference

Reference for the events emitted by the Zoom Video SDK for Web client, grouped by feature, with the payload each handler receives.

## Event Registration

```javascript
// Register
client.on('event-name', (payload) => { /* handle */ });

// Unregister
client.off('event-name', handler);
```
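An app usually registers many handlers at once and has to remove all of them on teardown. A minimal sketch of that pattern, assuming `off` matches handlers by reference as most event emitters do; `EventClient` and `subscribeAll` are hypothetical names, not SDK exports:

```typescript
type Handler = (payload: any) => void;

// Assumption: only the on/off surface is modeled, not the SDK's full client type.
interface EventClient {
  on(eventName: string, handler: Handler): void;
  off(eventName: string, handler: Handler): void;
}

// Hypothetical helper: registers every handler and returns a cleanup function.
function subscribeAll(client: EventClient, handlers: Record<string, Handler>): () => void {
  const entries = Object.entries(handlers);
  entries.forEach(([eventName, handler]) => client.on(eventName, handler));
  // The cleanup passes the exact same function references to off().
  return () => entries.forEach(([eventName, handler]) => client.off(eventName, handler));
}
```

Call the returned function when leaving the session or unmounting the component that owns the handlers.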

---

## Session Events

### connection-change

Fired when the connection state changes.

```typescript
client.on('connection-change', (payload: {
  state: 'Connected' | 'Connecting' | 'Reconnecting' | 'Closed' | 'Fail';
  reason?: string;
}) => {});
```

| State | Description |
|-------|-------------|
| `Connected` | Successfully connected to session |
| `Connecting` | Attempting to connect |
| `Reconnecting` | Lost connection, attempting reconnect |
| `Closed` | Disconnected from session |
| `Fail` | Connection failed |
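One way to consume these states is to map each to what the UI should show. In this sketch `ConnectionView`, `toConnectionView`, and the banner text are hypothetical, and keeping the session view mounted during `Reconnecting` is an assumed design choice:

```typescript
interface ConnectionChange {
  state: 'Connected' | 'Connecting' | 'Reconnecting' | 'Closed' | 'Fail';
  reason?: string;
}

// Hypothetical view model for the app's UI.
interface ConnectionView {
  banner: string | null;
  inSession: boolean;
}

function toConnectionView({ state, reason }: ConnectionChange): ConnectionView {
  switch (state) {
    case 'Connected':
      return { banner: null, inSession: true };
    case 'Connecting':
      return { banner: 'Connecting...', inSession: false };
    case 'Reconnecting':
      // Assumption: keep the session view up while the reconnect is in progress.
      return { banner: 'Connection lost, reconnecting...', inSession: true };
    case 'Closed':
    case 'Fail': {
      // reason is optional, so append it only when present.
      const label = state === 'Closed' ? 'Disconnected' : 'Connection failed';
      return { banner: reason ? `${label}: ${reason}` : label, inSession: false };
    }
  }
}
```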

---

## Participant Events

### user-added

Fired when one or more participants join the session.

```typescript
client.on('user-added', (payload: Participant[]) => {});

interface Participant {
  userId: number;
  displayName: string;
  avatar?: string;
  isHost: boolean;
  isManager: boolean;
  bVideoOn: boolean;
  muted: boolean;
  // ... more properties
}
```

### user-removed

Fired when one or more participants leave the session.

```typescript
client.on('user-removed', (payload: Participant[]) => {});
```

### user-updated

Fired when a participant's properties change, such as display name, mute state, or video state.

```typescript
client.on('user-updated', (payload: Participant[]) => {});
```
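Together, the three participant events can keep a local roster keyed by `userId` up to date. A minimal sketch; `createRoster` and `RosterEntry` are hypothetical:

```typescript
// Hypothetical subset of Participant used by this roster.
interface RosterEntry {
  userId: number;
  displayName: string;
  muted: boolean;
  bVideoOn: boolean;
}

function createRoster() {
  const users = new Map<number, RosterEntry>();
  return {
    users,
    onAdded: (payload: RosterEntry[]): void => {
      payload.forEach((user) => users.set(user.userId, user));
    },
    onRemoved: (payload: { userId: number }[]): void => {
      payload.forEach((user) => users.delete(user.userId));
    },
    onUpdated: (payload: RosterEntry[]): void => {
      payload.forEach((update) => {
        const existing = users.get(update.userId);
        // Merge into known users only; updates for unknown ids are ignored.
        if (existing) users.set(update.userId, { ...existing, ...update });
      });
    },
  };
}
```

Register `onAdded`, `onRemoved`, and `onUpdated` for `user-added`, `user-removed`, and `user-updated` respectively.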

---

## Video Events

### peer-video-state-change

Fired when a remote participant starts or stops video.

```typescript
client.on('peer-video-state-change', (payload: {
  action: 'Start' | 'Stop';
  userId: number;
}) => {});
```

**Critical**: Use this event to render a remote participant's video on `Start` and remove it on `Stop`.
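A minimal sketch of that render/remove logic. `VideoRenderer` is a hypothetical wrapper around whichever rendering calls your app uses (it is not an SDK type), and the guard against repeated events is a defensive assumption:

```typescript
interface PeerVideoChange {
  action: 'Start' | 'Stop';
  userId: number;
}

// Hypothetical wrapper around the app's actual video rendering calls.
interface VideoRenderer {
  attach(userId: number): void;
  detach(userId: number): void;
}

function createPeerVideoHandler(renderer: VideoRenderer) {
  // Tracks who is currently rendered so each user gets at most one tile.
  const rendered = new Set<number>();
  return ({ action, userId }: PeerVideoChange): void => {
    if (action === 'Start' && !rendered.has(userId)) {
      rendered.add(userId);
      renderer.attach(userId);
    } else if (action === 'Stop' && rendered.delete(userId)) {
      // Set.delete returns true only if the user was being rendered.
      renderer.detach(userId);
    }
  };
}
```

Wire it up with `client.on('peer-video-state-change', createPeerVideoHandler(renderer))`, storing the handler first if you plan to unregister it.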

### video-capturing-change

Fired when the local video capture state changes.

```typescript
client.on('video-capturing-change', (payload: {
  state: 'Started' | 'Stopped' | 'Failed';
}) => {});
```

### video-active-change

Fired when a participant's video becomes active or inactive.

```typescript
client.on('video-active-change', (payload: {
  state: VideoActiveState;
  userId: number;
}) => {});
```

### video-dimension-change

Fired when the dimensions of a received video change.

```typescript
client.on('video-dimension-change', (payload: {
  width: number;
  height: number;
  type: 'received';
}) => {});
```

### video-detailed-data-change

Fired when a participant's video details (resolution, frame rate, or quality) change.

```typescript
client.on('video-detailed-data-change', (payload: {
  userId: number;
  width?: number;
  height?: number;
  fps?: number;
  quality?: VideoQuality;
}) => {});
```

### video-spotlight-change

Fired when the list of spotlighted participants changes.

```typescript
client.on('video-spotlight-change', (payload: {
  spotlightList: { userId: number }[];
}) => {});
```

---

## Audio Events

### current-audio-change

Fired when the local audio state changes.

```typescript
client.on('current-audio-change', (payload: {
  action: 'join' | 'leave' | 'muted' | 'unmuted';
  type?: 'computer' | 'phone';
  source?: MutedSource | LeaveAudioSource;
}) => {});
```

| Action | Description |
|--------|-------------|
| `join` | Joined audio (computer or phone) |
| `leave` | Left audio |
| `muted` | Audio muted |
| `unmuted` | Audio unmuted |

| Source | Description |
|--------|-------------|
| `active` | User action |
| `passive(mute all)` | Host muted all |
| `passive(mute one)` | Host muted you |
| `passive` | Host unmuted you |
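The two tables combine naturally: `action` drives the state, and `source` tells you whether to notify the user. A minimal sketch, assuming `source` arrives as one of the strings listed above; `LocalAudio`, `reduceLocalAudio`, and the notice text are hypothetical:

```typescript
interface CurrentAudioChange {
  action: 'join' | 'leave' | 'muted' | 'unmuted';
  source?: string; // Assumption: one of the source strings in the table
}

// Hypothetical UI state for the local microphone control.
interface LocalAudio {
  joined: boolean;
  muted: boolean;
  notice?: string;
}

function reduceLocalAudio(prev: LocalAudio, { action, source }: CurrentAudioChange): LocalAudio {
  // Every host-initiated source in the table starts with "passive".
  const byHost = source !== undefined && source.startsWith('passive');
  switch (action) {
    case 'join':
      return { joined: true, muted: prev.muted };
    case 'leave':
      return { joined: false, muted: prev.muted };
    case 'muted':
      return { joined: prev.joined, muted: true, notice: byHost ? 'The host muted you' : undefined };
    case 'unmuted':
      return { joined: prev.joined, muted: false, notice: byHost ? 'The host unmuted you' : undefined };
  }
}
```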

### host-ask-unmute-audio

Fired when the host asks you to unmute.

```typescript
client.on('host-ask-unmute-audio', (payload: {
  reason: 'Unmute' | 'Spotlight' | 'Allow to talk';
}) => {});
```

### active-speaker

Fired when active speakers change.

```typescript
client.on('active-speaker', (payload: {
  userId: number;
  displayName: string;
}[]) => {});
```

The array is sorted by volume, loudest first.
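Because of that ordering, the first element is the speaker to highlight. A small sketch; `pickHighlightedSpeaker` is hypothetical, and keeping the previous speaker on an empty payload is an assumed design choice:

```typescript
interface ActiveSpeaker {
  userId: number;
  displayName: string;
}

// Hypothetical helper: returns the userId to highlight in a speaker view.
function pickHighlightedSpeaker(speakers: ActiveSpeaker[], previous: number | null): number | null {
  // Loudest first, so index 0 wins; an empty list keeps the previous highlight.
  return speakers.length > 0 ? speakers[0].userId : previous;
}
```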

### auto-play-audio-failed

Fired when the browser blocks audio autoplay.

```typescript
client.on('auto-play-audio-failed', () => {});
```

### current-audio-level-change

Fired when the local audio level changes.

```typescript
client.on('current-audio-level-change', (payload: {
  level: number;
}) => {});
```

### speaking-while-muted

Fired when the SDK detects that you are speaking while muted.

```typescript
client.on('speaking-while-muted', () => {});
```

---

## Screen Share Events

### active-share-change

Fired when someone starts or stops sharing.

```typescript
client.on('active-share-change', (payload: {
  state: 'Active' | 'Inactive';
  userId: number;
}) => {});
```
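A viewer typically needs to know whose share to display. A minimal sketch with a hypothetical `nextActiveSharer` helper; ignoring an `Inactive` event for anyone other than the current sharer is a defensive assumption about event ordering:

```typescript
interface ActiveShareChange {
  state: 'Active' | 'Inactive';
  userId: number;
}

// Hypothetical helper: returns the userId whose share should be shown, or null.
function nextActiveSharer(current: number | null, { state, userId }: ActiveShareChange): number | null {
  if (state === 'Active') return userId;
  // Clear the view only when the participant being shown is the one who stopped.
  return current === userId ? null : current;
}
```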

### peer-share-state-change

Fired when a remote participant starts or stops sharing.

```typescript
client.on('peer-share-state-change', (payload: {
  action: 'Start' | 'Stop';
  userId: number;
}) => {});
```

### passively-stop-share

Fired when you're forced to stop sharing.

```typescript
client.on('passively-stop-share', (payload: PassiveStopShareReason) => {});

// Reasons: 'PrivilegeChange', 'AnotherShareStarted', etc.
```

### share-content-change

Fired when the sharer switches to a different window or tab.

```typescript
client.on('share-content-change', (payload: {
  userId: number;
}) => {});
```

### share-content-dimension-change

Fired when the dimensions of shared content change, for either the received or the sent share (note the literal `'sended'`).

```typescript
client.on('share-content-dimension-change', (payload: {
  width: number;
  height: number;
  type: 'received' | 'sended';
}) => {});
```

### share-privilege-change

Fired when the share privilege changes.

```typescript
client.on('share-privilege-change', (payload: {
  privilege: SharePrivilege;
}) => {});
```

### share-audio-change

Fired when share audio is turned on or off.

```typescript
client.on('share-audio-change', (payload: {
  state: 'on' | 'off';
}) => {});
```

---

## Chat Events

### chat-on-message

Fired when a chat message is received.

```typescript
client.on('chat-on-message', (payload: {
  id: string;
  message: string;
  sender: { userId: number; name: string; avatar?: string };
  receiver: { userId: number; name: string } | 'everyone';
  timestamp: number;
  isPrivate: boolean;
}) => {});
```
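Since `receiver` is either an object or the string `'everyone'`, it has to be narrowed before reading `name`. A minimal sketch based on the payload above; `formatChatLine` and the output format are hypothetical:

```typescript
// Subset of the chat-on-message payload needed for display.
interface ChatMessage {
  message: string;
  sender: { userId: number; name: string };
  receiver: { userId: number; name: string } | 'everyone';
  isPrivate: boolean;
}

// Hypothetical formatter for a single chat line.
function formatChatLine({ message, sender, receiver, isPrivate }: ChatMessage): string {
  // Narrow the union: a string has no name property.
  const target = receiver === 'everyone' ? 'Everyone' : receiver.name;
  const suffix = isPrivate ? ' (private)' : '';
  return `${sender.name} to ${target}${suffix}: ${message}`;
}
```

Message text comes from other participants, so insert it with `textContent` rather than `innerHTML`.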

### chat-privilege-change

Fired when the chat privilege changes.

```typescript
client.on('chat-privilege-change', (payload: {
  chatPrivilege: ChatPrivilege;
}) => {});
```

### chat-file-upload-progress

Fired as a chat file upload progresses or changes status.

```typescript
client.on('chat-file-upload-progress', (payload: {
  fileName: string;
  fileSize: number;
  progress: number;
  status: ChatFileUploadStatus;
  receiverId: number;
  retryToken?: string;
}) => {});
```

### chat-file-download-progress

Fired as a chat file download progresses or changes status.

```typescript
client.on('chat-file-download-progress', (payload: {
  fileName: string;
  fileSize: number;
  progress: number;
  status: ChatFileDownloadStatus;
  fileUrl: string;
  fileBlob?: Blob;
  senderId: number;
}) => {});
```

---

## Recording Events

### recording-change

Fired when the cloud recording state changes.

```typescript
client.on('recording-change', (payload: {
  state: RecordingStatus;
}) => {});
```

| Status | Description |
|--------|-------------|
| `Recording` | Recording in progress |
| `Paused` | Recording paused |
| `Stopped` | Recording stopped |
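These statuses map directly onto a recording indicator. A small sketch, assuming `RecordingStatus` values are the strings in the table; `recordingIndicator` and the labels are hypothetical:

```typescript
// Assumption: status values match the table above.
type CloudRecordingState = 'Recording' | 'Paused' | 'Stopped';

// Hypothetical labels; null means the indicator is hidden.
const INDICATOR_LABELS: Record<CloudRecordingState, string | null> = {
  Recording: 'Recording',
  Paused: 'Recording paused',
  Stopped: null,
};

function recordingIndicator(payload: { state: CloudRecordingState }): string | null {
  return INDICATOR_LABELS[payload.state];
}
```

Typing the table as a `Record` makes the compiler flag any status that has no label.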

### individual-recording-change

Fired when the individual recording state changes, or when consent is requested, accepted, or declined.

```typescript
client.on('individual-recording-change', (payload: {
  state: RecordingStatus | 'Ask' | 'Accept' | 'Decline';
  userId?: number;
}) => {});
```

---

## Live Transcription Events

### caption-message

Fired when transcription text is received.

```typescript
client.on('caption-message', (payload: {
  msgId: string;
  text: string;
  userId: number;
  displayName: string;
  source: 'caption' | 'translation';
  language: string;
  done: boolean;  // true = final, false = interim
  timestamp: number;
}) => {});
```
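Interim text should be overwritten as it is refined, while final text should be kept. A minimal sketch that keeps one interim line per speaker; `createTranscript` is hypothetical:

```typescript
// Subset of the caption-message payload.
interface CaptionMessage {
  userId: number;
  text: string;
  displayName: string;
  done: boolean;
}

function createTranscript() {
  const interim = new Map<number, string>(); // userId -> latest provisional line
  const finalized: string[] = [];
  return {
    onCaption: ({ userId, text, displayName, done }: CaptionMessage): void => {
      const line = `${displayName}: ${text}`;
      if (done) {
        interim.delete(userId);
        finalized.push(line);
      } else {
        interim.set(userId, line); // Replaces any earlier interim text
      }
    },
    // Final lines first, followed by whatever is still in progress.
    lines: (): string[] => finalized.concat(Array.from(interim.values())),
  };
}
```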

### caption-status

Fired when the caption status changes.

```typescript
client.on('caption-status', (payload: {
  autoCaption: boolean;
  language?: string;
  lang?: number;
  sessionLanguage?: string;
  translationStarted?: boolean;
}) => {});
```

### caption-enable

Fired when captions are enabled or disabled.

```typescript
client.on('caption-enable', (isEnabled: boolean) => {});
```

### caption-language-lock

Fired when the caption language is locked or unlocked.

```typescript
client.on('caption-language-lock', (isLocked: boolean) => {});
```

### caption-host-disable

Fired when host disables captions.

```typescript
client.on('caption-host-disable', (isDisabled: boolean) => {});
```

---

## Device Events

### device-change

Fired when a device is added or removed. The handler receives no payload.

```typescript
client.on('device-change', () => {});
```

### device-permission-change

Fired when the microphone or camera permission changes.

```typescript
client.on('device-permission-change', (payload: {
  name: 'microphone' | 'camera';
  state: 'granted' | 'denied' | 'prompt';
}) => {});
```
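Each event reports one device, so the app has to remember the latest state for both. A minimal sketch; `createPermissionTracker` is hypothetical:

```typescript
type MediaDeviceName = 'microphone' | 'camera';
type DeviceAccess = 'granted' | 'denied' | 'prompt';

function createPermissionTracker() {
  // Empty until an event reports a state for a device.
  const states: Partial<Record<MediaDeviceName, DeviceAccess>> = {};
  const devices: MediaDeviceName[] = ['microphone', 'camera'];
  return {
    onChange: (payload: { name: MediaDeviceName; state: DeviceAccess }): void => {
      states[payload.name] = payload.state;
    },
    // Devices currently denied, e.g. to show a "check browser settings" hint.
    denied: (): MediaDeviceName[] => devices.filter((device) => states[device] === 'denied'),
  };
}
```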

---

## Network & Quality Events

### network-quality-change

Fired when a participant's uplink or downlink network quality changes.

```typescript
client.on('network-quality-change', (payload: {
  userId: number;
  type: 'uplink' | 'downlink';
  level: number;  // 0-5 (0=unknown, 1=bad, 5=excellent)
}) => {});
```
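Uplink and downlink arrive as separate events, so a single per-user indicator has to combine them. A minimal sketch that shows the worse known direction, using the scale in the comment above; `createQualityTracker` and the "worst direction wins" rule are assumptions:

```typescript
interface NetworkQualityChange {
  userId: number;
  type: 'uplink' | 'downlink';
  level: number;
}

function createQualityTracker() {
  const levels = new Map<number, { uplink: number; downlink: number }>();
  return {
    onChange: ({ userId, type, level }: NetworkQualityChange): void => {
      // A direction with no event yet starts at 0 (unknown).
      const entry = levels.get(userId) ?? { uplink: 0, downlink: 0 };
      entry[type] = level;
      levels.set(userId, entry);
    },
    // Assumption: the weaker known direction represents the user; 0 if none is known.
    overall: (userId: number): number => {
      const entry = levels.get(userId);
      if (!entry) return 0;
      const known = [entry.uplink, entry.downlink].filter((level) => level > 0);
      return known.length > 0 ? Math.min(...known) : 0;
    },
  };
}
```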

### video-statistic-data-change

Fired when video statistics change.

```typescript
client.on('video-statistic-data-change', (payload: {
  type: 'VIDEO_QOS_DATA';
  data: {
    encoding: boolean;  // true=send, false=receive
    width: number;
    height: number;
    fps: number;
    bitrate: number;
    avg_loss: number;
    max_loss: number;
    jitter: number;
    rtt: number;
  };
}) => {});
```

### audio-statistic-data-change

Fired when audio statistics change.

```typescript
client.on('audio-statistic-data-change', (payload: {
  type: 'AUDIO_QOS_DATA';
  data: {
    encoding: boolean;
    bitrate: number;
    avg_loss: number;
    max_loss: number;
    jitter: number;
    rtt: number;
    sample_rate: number;
  };
}) => {});
```
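Both statistics events share a `type` tag and an `encoding` flag, so one handler can file samples by media and direction. A minimal sketch, assuming `encoding` has the same send/receive meaning for audio as for video; `createQosStore` and its keys are hypothetical:

```typescript
// Fields common to the audio and video statistics payloads.
interface QosSample {
  encoding: boolean;
  bitrate: number;
  avg_loss: number;
  jitter: number;
  rtt: number;
}

interface QosPayload {
  type: 'VIDEO_QOS_DATA' | 'AUDIO_QOS_DATA';
  data: QosSample;
}

function createQosStore() {
  const latest = new Map<string, QosSample>();
  return {
    latest,
    onStats: ({ type, data }: QosPayload): void => {
      const media = type === 'VIDEO_QOS_DATA' ? 'video' : 'audio';
      // Assumption: true=send, false=receive for both media types.
      const direction = data.encoding ? 'send' : 'receive';
      latest.set(`${media}:${direction}`, data); // Keeps only the newest sample
    },
  };
}
```

Register `onStats` for both `video-statistic-data-change` and `audio-statistic-data-change`.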

---

## Command Channel Events

### command-channel-status

Fired when the command channel status changes.

```typescript
client.on('command-channel-status', (payload: ConnectionState) => {});
```

### command-channel-message

Fired when a command channel message is received.

```typescript
client.on('command-channel-message', (payload: {
  msgid: string;
  senderId: string;
  senderName: string;
  text: string;
  timestamp: number;
}) => {});
```
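The payload carries a plain `text` string, so any structure is up to the app. A minimal sketch, assuming an app-level convention (not an SDK format) of JSON objects with a `type` field; `AppCommand` and `parseCommand` are hypothetical:

```typescript
// Hypothetical app-level message shape, serialized as JSON by the sender.
interface AppCommand {
  type: string;
  data?: unknown;
}

function parseCommand(text: string): AppCommand | null {
  let parsed: unknown;
  try {
    parsed = JSON.parse(text);
  } catch {
    return null; // Not JSON
  }
  if (typeof parsed !== 'object' || parsed === null) return null;
  const { type, data } = parsed as { type?: unknown; data?: unknown };
  // Reject objects without a string type field.
  return typeof type === 'string' ? { type, data } : null;
}
```

Returning `null` instead of throwing keeps one malformed message from breaking the handler.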

---

## Live Stream Events

### live-stream-status

Fired when the live stream status changes.

```typescript
client.on('live-stream-status', (status: LiveStreamStatus) => {});
```

---

## Far End Camera Control Events

### far-end-camera-request-control

Fired when another participant requests control of your camera.

```typescript
client.on('far-end-camera-request-control', (payload: {
  userId: number;
  displayName: string;
  currentControllingUserId?: number;
  currentControllingDisplayName?: string;
}) => {});
```
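The optional `currentControlling*` fields let an approval prompt mention who already has control. A small sketch; `describeControlRequest` and the wording are hypothetical:

```typescript
interface CameraControlRequest {
  userId: number;
  displayName: string;
  currentControllingUserId?: number;
  currentControllingDisplayName?: string;
}

// Hypothetical helper: builds the text for an approve/decline prompt.
function describeControlRequest(request: CameraControlRequest): string {
  const base = `${request.displayName} wants to control your camera`;
  // The field is optional, so it may be absent.
  if (request.currentControllingUserId === undefined) return base;
  const controller = request.currentControllingDisplayName ?? 'another participant';
  return `${base} (currently controlled by ${controller})`;
}
```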

### far-end-camera-response-control

Fired when a camera control request is approved or declined.

```typescript
client.on('far-end-camera-response-control', (payload: {
  userId: number;
  displayName: string;
  isApproved: boolean;
  reason?: FarEndCameraControlDeclinedReason;
}) => {});
```

### far-end-camera-capability-change

Fired when a participant's pan-tilt-zoom (PTZ) camera capabilities change.

```typescript
client.on('far-end-camera-capability-change', (payload: {
  userId: number;
  ptz: PTZCameraCapability;
}) => {});
```

---

## Subsession Events

### subsession-invite-to-join

Fired when you are invited to join a subsession.

```typescript
client.on('subsession-invite-to-join', (payload: {
  subsessionId: string;
  subsessionName: string;
}) => {});
```

### subsession-broadcast-message

Fired when a broadcast message is received.

```typescript
client.on('subsession-broadcast-message', (payload: {
  message: string;
}) => {});
```

### subsession-state-change

Fired when the subsession state changes.

```typescript
client.on('subsession-state-change', (payload: {
  status: SubsessionStatus;
}) => {});
```

---

## Whiteboard Events

### whiteboard-status-change

Fired when the whiteboard status changes.

```typescript
client.on('whiteboard-status-change', (status: WhiteboardStatus) => {});
```

### peer-whiteboard-state-change

Fired when a remote participant starts or stops a whiteboard.

```typescript
client.on('peer-whiteboard-state-change', (payload: {
  action: 'Start' | 'Stop';
  userId: number;
}) => {});
```

---

## Event Categories Quick Reference

| Category | Events |
|----------|--------|
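| **Session** | `connection-change` |
| **Participants** | `user-added`, `user-removed`, `user-updated` |
| **Video** | `peer-video-state-change`, `video-capturing-change`, `video-active-change`, `video-dimension-change`, `video-detailed-data-change`, `video-spotlight-change` |
| **Audio** | `current-audio-change`, `host-ask-unmute-audio`, `active-speaker`, `auto-play-audio-failed`, `current-audio-level-change`, `speaking-while-muted` |
| **Share** | `active-share-change`, `peer-share-state-change`, `passively-stop-share`, `share-content-change`, `share-content-dimension-change`, `share-privilege-change`, `share-audio-change` |
| **Chat** | `chat-on-message`, `chat-privilege-change`, `chat-file-*-progress` |
| **Recording** | `recording-change`, `individual-recording-change` |
| **Transcription** | `caption-message`, `caption-status`, `caption-enable`, `caption-language-lock`, `caption-host-disable` |
| **Device** | `device-change`, `device-permission-change` |
| **Network** | `network-quality-change`, `*-statistic-data-change` |
| **Command Channel** | `command-channel-status`, `command-channel-message` |
| **Live Stream** | `live-stream-status` |
| **Far End Camera** | `far-end-camera-request-control`, `far-end-camera-response-control`, `far-end-camera-capability-change` |
| **Subsession** | `subsession-invite-to-join`, `subsession-broadcast-message`, `subsession-state-change` |
| **Whiteboard** | `whiteboard-status-change`, `peer-whiteboard-state-change` |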

---

## Related Documentation

- [Event Handling Examples](../examples/event-handling.md)
- [API Reference](web-reference.md)
