# Zoom Video SDK Web - API Reference

## Overview

This reference provides the complete API for the Zoom Video SDK for Web. The SDK follows a hierarchical pattern:

```
ZoomVideo (module)
  └── VideoClient (singleton)
      ├── Stream (media operations)
      └── Feature Clients (chat, recording, etc.)
```

**Official API Reference**: https://marketplacefront.zoom.us/sdk/custom/web/modules.html

---

## Level 0: ZoomVideo Module

### Static Methods and Properties

| Member | Returns / Type | Description |
|--------|----------------|-------------|
| `createClient()` | `VideoClient` | Creates/returns the singleton client |
| `destroyClient()` | `Promise<void>` | Destroys the client instance |
| `checkSystemRequirements()` | `MediaCompatibility` | Check browser compatibility |
| `checkFeatureRequirements()` | `SupportFeatures` | Check feature support |
| `getDevices(skip?)` | `Promise<MediaDeviceInfo[]>` | Enumerate media devices |
| `preloadDependentAssets(path?)` | `void` | Preload SDK assets |
| `createLocalVideoTrack(id?)` | `LocalVideoTrack` | Create local video track for preview |
| `createLocalAudioTrack(id?)` | `LocalAudioTrack` | Create local audio track for preview |
| `VERSION` | `string` | SDK version |

### MediaCompatibility Interface

```typescript
interface MediaCompatibility {
  audio: boolean;   // Audio support
  video: boolean;   // Video support
  screen: boolean;  // Screen share support
}
```

### SupportFeatures Interface

```typescript
interface SupportFeatures {
  platform: string;            // Browser/platform info
  supportFeatures: string[];   // Supported features
  unSupportFeatures: string[]; // Unsupported features
}
```
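
A minimal sketch of a pre-join check that combines both compatibility calls. `ZoomVideoPreflight` and `findUnsupported` are hypothetical names; the interface only mirrors the signatures listed above so the example runs without the SDK.

```typescript
// Assumption: hypothetical subset of the ZoomVideo module, typed from the tables above.
interface ZoomVideoPreflight {
  checkSystemRequirements(): { audio: boolean; video: boolean; screen: boolean };
  checkFeatureRequirements(): { unSupportFeatures: string[] };
}

// Hypothetical helper: lists everything the current browser cannot do.
function findUnsupported(zoom: ZoomVideoPreflight): string[] {
  const media = zoom.checkSystemRequirements();
  const missing: string[] = [];
  if (!media.audio) missing.push('audio');
  if (!media.video) missing.push('video');
  if (!media.screen) missing.push('screen');
  // Append the feature names the SDK reports as unsupported.
  return missing.concat(zoom.checkFeatureRequirements().unSupportFeatures);
}
```

An empty result means neither check reported a problem.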

---

## Level 1: VideoClient

### Session Lifecycle

| Method | Parameters | Returns | Description |
|--------|------------|---------|-------------|
| `init` | `(language, dependentAssets, options?)` | `ExecutedResult` | Initialize SDK |
| `join` | `(topic, token, userName, password?, timeout?)` | `ExecutedResult` | Join session |
| `leave` | `(end?)` | `ExecutedResult` | Leave the session, or end it when `end` is `true` |
| `on` | `(event, callback)` | `void` | Subscribe to events |
| `off` | `(event, callback)` | `void` | Unsubscribe from events |

### InitOptions Interface

```typescript
interface InitOptions {
  patchJsMedia?: boolean;          // Patch JS media (recommended: true)
  webrtc?: boolean;                // Enable WebRTC mode for HD
  enforceMultipleVideos?: boolean; // Force multi-video mode
  stayAwake?: boolean;             // Prevent screen sleep
}
```
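
A minimal sketch of the call order: `init`, then `join`, then `getMediaStream`. `SessionClient` and `joinSession` are hypothetical names.

```typescript
// Hypothetical subset of VideoClient; ExecutedResult is modeled as a promise.
interface SessionClient<S> {
  init(language: string, dependentAssets: string, options?: { patchJsMedia?: boolean }): Promise<unknown>;
  join(topic: string, token: string, userName: string, password?: string): Promise<unknown>;
  getMediaStream(): S;
}

// Hypothetical helper: initializes, joins, and returns the media stream.
async function joinSession<S>(
  client: SessionClient<S>,
  topic: string,
  token: string,
  userName: string,
): Promise<S> {
  await client.init('en-US', 'Global', { patchJsMedia: true });
  await client.join(topic, token, userName);
  // The stream is requested only after join has resolved.
  return client.getMediaStream();
}
```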

### Participant Methods

| Method | Returns | Description |
|--------|---------|-------------|
| `getAllUser()` | `Participant[]` | Get all participants |
| `getCurrentUserInfo()` | `Participant` | Get current user |
| `getUser(userId)` | `Participant \| undefined` | Get user by ID |
| `getSessionHost()` | `Participant \| undefined` | Get session host |
| `getSessionInfo()` | `SessionInfo` | Get session info |
| `isHost()` | `boolean` | Whether the current user is the host |
| `isManager()` | `boolean` | Whether the current user is a manager |
| `isOriginalHost()` | `boolean` | Whether the current user is the original host |

### Host Controls

| Method | Parameters | Returns | Description |
|--------|------------|---------|-------------|
| `makeHost` | `(userId)` | `ExecutedResult` | Make user host |
| `makeManager` | `(userId)` | `ExecutedResult` | Make user manager |
| `revokeManager` | `(userId)` | `ExecutedResult` | Remove manager |
| `removeUser` | `(userId)` | `ExecutedResult` | Remove user from session |
| `changeName` | `(name, userId?)` | `ExecutedResult` | Change display name |
| `reclaimHost` | `()` | `ExecutedResult` | Reclaim host (original host only) |
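
One way to use these controls is to hand off the host role before leaving. `HostClient` and `handOffAndLeave` are hypothetical names, and the sketch assumes `leave(false)` leaves without ending the session.

```typescript
// Assumption: hypothetical subset of VideoClient.
interface HostClient {
  isHost(): boolean;
  makeHost(userId: number): Promise<unknown>;
  leave(end?: boolean): Promise<unknown>;
}

// Hypothetical helper: promotes a successor (if we are host), then leaves.
async function handOffAndLeave(client: HostClient, successorId: number): Promise<void> {
  if (client.isHost()) {
    await client.makeHost(successorId);
  }
  // Assumption: end = false keeps the session running for the others.
  await client.leave(false);
}
```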

### Feature Client Getters

| Method | Returns | Description |
|--------|---------|-------------|
| `getMediaStream()` | `Stream` | Get media stream (call only after `join` completes) |
| `getChatClient()` | `ChatClient` | Get chat client |
| `getCommandClient()` | `CommandChannel` | Get command channel |
| `getRecordingClient()` | `RecordingClient` | Get recording client |
| `getLiveTranscriptionClient()` | `LiveTranscriptionClient` | Get transcription client |
| `getLiveStreamClient()` | `LiveStreamClient` | Get live stream client |
| `getSubsessionClient()` | `SubsessionClient` | Get subsession client |
| `getWhiteboardClient()` | `WhiteboardClient` | Get whiteboard client |
| `getBroadcastStreamingClient()` | `BroadcastStreamingClient` | Get broadcast client |
| `getRealTimeMediaStreamsClient()` | `RealTimeMediaStreamsClient` | Get RTMS client |
| `getLoggerClient(options?)` | `LoggerClient` | Get logger client |

### Participant Interface

```typescript
interface Participant {
  userId: number;           // Unique user ID
  displayName: string;      // Display name
  bVideoOn: boolean;        // Is video on
  muted: boolean;           // Is audio muted
  audio: '' | 'computer' | 'phone';  // Audio type
  sharerOn: boolean;        // Is sharing screen
  bShareAudioOn: boolean;   // Is sharing audio
  isHost: boolean;          // Is host
}
```
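
A minimal sketch that uses `bVideoOn` to find remote participants whose cameras are already on, for example right after joining. `RosterClient` and `remoteVideoUserIds` are hypothetical names.

```typescript
// Assumption: hypothetical subset of VideoClient, using only two Participant fields.
interface RosterClient {
  getAllUser(): { userId: number; bVideoOn: boolean }[];
  getCurrentUserInfo(): { userId: number };
}

// Hypothetical helper: IDs of other participants with video on.
function remoteVideoUserIds(client: RosterClient): number[] {
  const selfId = client.getCurrentUserInfo().userId;
  return client
    .getAllUser()
    .filter((user) => user.bVideoOn && user.userId !== selfId)
    .map((user) => user.userId);
}
```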

---

## Level 2: Stream (Media Operations)

### Video Methods

| Method | Parameters | Returns | Description |
|--------|------------|---------|-------------|
| `startVideo` | `(options?)` | `ExecutedResult` | Start camera |
| `stopVideo` | `()` | `ExecutedResult` | Stop camera |
| `attachVideo` | `(userId, quality, element?)` | `Promise<VideoPlayer>` | Attach video to DOM |
| `detachVideo` | `(userId, element?)` | `Promise<VideoPlayer \| VideoPlayer[]>` | Detach video |
| `switchCamera` | `(cameraId)` | `ExecutedResult` | Switch camera |
| `getCameraList` | `()` | `MediaDevice[]` | Get cameras |
| `getActiveCamera` | `()` | `string` | Get active camera ID |
| `mirrorVideo` | `(enable)` | `ExecutedResult` | Mirror video |
| `spotlightVideo` | `(userId)` | `ExecutedResult` | Spotlight user |
| `screenshotVideo` | `(userId?)` | `Promise<Blob>` | Screenshot video |

### Video Capability Methods

| Method | Returns | Description |
|--------|---------|-------------|
| `isSupportHDVideo()` | `boolean` | Whether HD video is supported |
| `getVideoMaxQuality()` | `VideoQuality` | Get the maximum video quality |
| `getMaxRenderableVideos()` | `number` | Get the maximum number of renderable videos |
| `isSupportMultipleVideos()` | `boolean` | Whether multiple videos are supported |
| `isSupportVirtualBackground()` | `boolean` | Whether virtual background is supported |
| `isCapturingVideo()` | `boolean` | Whether video is being captured |

### VideoQuality Enum

```typescript
enum VideoQuality {
  Video_90P = 0,
  Video_180P = 1,
  Video_360P = 2,
  Video_720P = 3,
  Video_1080P = 4
}
```
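
Because the enum values increase with resolution, a requested quality can be capped with `Math.min`. `QualityStream` and `pickQuality` are hypothetical names, and treating 360p as the ceiling without HD support is an assumption.

```typescript
// Assumption: hypothetical subset of Stream; VideoQuality is modeled by its numeric values.
interface QualityStream {
  isSupportHDVideo(): boolean;
  getVideoMaxQuality(): number;
}

const VIDEO_360P = 2; // VideoQuality.Video_360P

// Hypothetical helper: highest allowed quality not above the requested one.
function pickQuality(stream: QualityStream, requested: number): number {
  const max = stream.getVideoMaxQuality();
  // Assumption: without HD support, stay at or below 360p.
  const cap = stream.isSupportHDVideo() ? max : Math.min(max, VIDEO_360P);
  return Math.min(requested, cap);
}
```

The result can be passed as the `quality` argument of `attachVideo`.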

### Virtual Background Methods

| Method | Parameters | Returns | Description |
|--------|------------|---------|-------------|
| `updateVirtualBackgroundImage` | `(image)` | `ExecutedResult` | Set virtual background |
| `previewVirtualBackground` | `(canvas, image)` | `ExecutedResult` | Preview virtual BG |
| `stopPreviewVirtualBackground` | `()` | `ExecutedResult` | Stop preview |
| `getVirtualbackgroundStatus` | `()` | `VirtualBackgroundStatus` | Get VB status |

**Accepted values for `image`:**
- `'blur'`: Blur background
- `'https://example.com/image.jpg'`: Custom image URL
- `undefined`: Remove virtual background
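
A minimal sketch that applies one of these values only when the browser supports virtual backgrounds. `BackgroundStream` and `applyBackground` are hypothetical names.

```typescript
// Assumption: hypothetical subset of Stream.
interface BackgroundStream {
  isSupportVirtualBackground(): boolean;
  updateVirtualBackgroundImage(image: string | undefined): Promise<unknown>;
}

// Hypothetical helper: image is 'blur', an image URL, or undefined to remove.
// Resolves to false when the feature is unsupported and nothing was changed.
async function applyBackground(stream: BackgroundStream, image?: string): Promise<boolean> {
  if (!stream.isSupportVirtualBackground()) return false;
  await stream.updateVirtualBackgroundImage(image);
  return true;
}
```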

### Audio Methods

| Method | Parameters | Returns | Description |
|--------|------------|---------|-------------|
| `startAudio` | `(options?)` | `ExecutedResult` | Start audio |
| `stopAudio` | `()` | `ExecutedResult` | Stop audio |
| `muteAudio` | `(userId?)` | `ExecutedResult` | Mute audio |
| `unmuteAudio` | `(userId?)` | `ExecutedResult` | Unmute audio |
| `muteAllAudio` | `()` | `ExecutedResult` | Mute all (host) |
| `unmuteAllAudio` | `()` | `ExecutedResult` | Unmute all (host) |
| `switchMicrophone` | `(micId)` | `ExecutedResult` | Switch microphone |
| `switchSpeaker` | `(speakerId)` | `ExecutedResult` | Switch speaker |
| `getMicList` | `()` | `MediaDevice[]` | Get microphones |
| `getSpeakerList` | `()` | `MediaDevice[]` | Get speakers |
| `getActiveMicrophone` | `()` | `string` | Get active mic ID |
| `getActiveSpeaker` | `()` | `string` | Get active speaker ID |
| `isAudioMuted` | `(userId?)` | `boolean` | Is audio muted |
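
A minimal sketch of a mute button. `MuteStream` and `toggleMute` are hypothetical names, and it is assumed that omitting `userId` targets the current user.

```typescript
// Assumption: hypothetical subset of Stream.
interface MuteStream {
  isAudioMuted(userId?: number): boolean;
  muteAudio(userId?: number): Promise<unknown>;
  unmuteAudio(userId?: number): Promise<unknown>;
}

// Hypothetical helper: flips the mute state and resolves to the new state.
async function toggleMute(stream: MuteStream): Promise<boolean> {
  // Assumption: calling without userId refers to the current user.
  if (stream.isAudioMuted()) {
    await stream.unmuteAudio();
    return false;
  }
  await stream.muteAudio();
  return true;
}
```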

### Screen Share Methods

| Method | Parameters | Returns | Description |
|--------|------------|---------|-------------|
| `startShareScreen` | `(canvas, options?)` | `ExecutedResult` | Start sharing |
| `stopShareScreen` | `()` | `ExecutedResult` | Stop sharing |
| `startShareView` | `(canvas, userId)` | `ExecutedResult` | View share |
| `stopShareView` | `()` | `ExecutedResult` | Stop viewing |
| `attachShareView` | `(userId, element?)` | `Promise<VideoPlayer>` | Attach share view |
| `detachShareView` | `(userId, element?)` | `Promise<VideoPlayer>` | Detach share view |
| `pauseShareScreen` | `()` | `ExecutedResult` | Pause share |
| `resumeShareScreen` | `()` | `ExecutedResult` | Resume share |
| `getActiveShareUserId` | `()` | `number` | Get sharer user ID |
| `getShareStatus` | `()` | `ShareStatus` | Get share status |
| `getShareUserList` | `()` | `Participant[]` | Get sharers |
| `lockShare` | `(isLocked)` | `ExecutedResult` | Lock share (host) |
| `setSharePrivilege` | `(privilege)` | `ExecutedResult` | Set share privilege |
| `isStartShareScreenWithVideoElement` | `()` | `boolean` | `true` if `startShareScreen` needs a video element, `false` for a canvas |

### ScreenShareOption Interface

```typescript
interface ScreenShareOption {
  requestReadReceipt?: boolean;  // Request read receipt
  secondaryAudio?: boolean;      // Share with audio
  optimizedForVideo?: boolean;   // Optimize for video
}
```
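
A minimal sketch that starts a share with the element type the SDK asks for. `ShareStartStream` and `startShare` are hypothetical names; the element types are left generic so the example does not depend on the DOM.

```typescript
// Assumption: hypothetical subset of Stream; V and C stand for video and canvas elements.
interface ShareStartStream<V, C> {
  isStartShareScreenWithVideoElement(): boolean;
  startShareScreen(element: V | C, options?: { requestReadReceipt?: boolean }): Promise<unknown>;
}

// Hypothetical helper: starts sharing and resolves to the element that was used.
async function startShare<V, C>(stream: ShareStartStream<V, C>, video: V, canvas: C): Promise<V | C> {
  const element = stream.isStartShareScreenWithVideoElement() ? video : canvas;
  await stream.startShareScreen(element, { requestReadReceipt: true });
  return element;
}
```

Returning the chosen element lets the caller show it and hide the other one.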

### ShareStatus Enum

```typescript
enum ShareStatus {
  Sharing = 'Sharing',
  Paused = 'Paused',
  End = 'End'
}
```
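
A minimal sketch of a pause/resume button driven by `getShareStatus`. `SharePauseStream` and `togglePause` are hypothetical names, and the local `ShareState` object stands in for the SDK's `ShareStatus` enum, which real code should import instead.

```typescript
// Assumption: local stand-in for the ShareStatus enum above.
const ShareState = { Sharing: 'Sharing', Paused: 'Paused', End: 'End' } as const;

// Assumption: hypothetical subset of Stream.
interface SharePauseStream {
  getShareStatus(): string;
  pauseShareScreen(): Promise<unknown>;
  resumeShareScreen(): Promise<unknown>;
}

// Hypothetical helper: pauses an active share, resumes a paused one, ignores an ended one.
async function togglePause(stream: SharePauseStream): Promise<void> {
  const current = stream.getShareStatus();
  if (current === ShareState.Sharing) {
    await stream.pauseShareScreen();
  } else if (current === ShareState.Paused) {
    await stream.resumeShareScreen();
  }
}
```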

### Processor Methods

| Method | Parameters | Returns | Description |
|--------|------------|---------|-------------|
| `createProcessor` | `(params)` | `Promise<Processor>` | Create processor |
| `addProcessor` | `(processor)` | `Promise<"">` | Add processor |
| `removeProcessor` | `(processor)` | `Promise<"">` | Remove processor |
| `isSupportVideoProcessor` | `()` | `boolean` | Video processor support |
| `isSupportAudioProcessor` | `()` | `boolean` | Audio processor support |
| `isSupportShareProcessor` | `()` | `boolean` | Share processor support |
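
A minimal sketch of the processor lifecycle: check support, create, add, and later remove. `ProcessorStream` and `installVideoProcessor` are hypothetical names; the shape of `params` is not described here, so it is passed through unchanged.

```typescript
// Assumption: hypothetical subset of Stream; P stands for the Processor type.
interface ProcessorStream<P> {
  isSupportVideoProcessor(): boolean;
  createProcessor(params: unknown): Promise<P>;
  addProcessor(processor: P): Promise<''>;
  removeProcessor(processor: P): Promise<''>;
}

// Hypothetical helper: resolves to a cleanup function, or undefined if unsupported.
async function installVideoProcessor<P>(
  stream: ProcessorStream<P>,
  params: unknown,
): Promise<(() => Promise<''>) | undefined> {
  if (!stream.isSupportVideoProcessor()) return undefined;
  const processor = await stream.createProcessor(params);
  await stream.addProcessor(processor);
  return () => stream.removeProcessor(processor);
}
```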

---

## Level 2: Feature Clients

### ChatClient

| Method | Parameters | Returns | Description |
|--------|------------|---------|-------------|
| `send` | `(message)` | `ExecutedResult` | Send to all |
| `sendToUser` | `(userId, message)` | `ExecutedResult` | Send to user |
| `sendFile` | `(file, receiverId)` | `ExecutedResult` | Send file |
| `downloadFile` | `(fileUrl, options)` | `ExecutedResult` | Download file |

### CommandChannel

| Method | Parameters | Returns | Description |
|--------|------------|---------|-------------|
| `send` | `(text)` | `ExecutedResult` | Send to all |
| `sendToUser` | `(userId, text)` | `ExecutedResult` | Send to user |

### RecordingClient

| Method | Returns | Description |
|--------|---------|-------------|
| `startCloudRecording()` | `ExecutedResult` | Start recording (host) |
| `stopCloudRecording()` | `ExecutedResult` | Stop recording |
| `pauseCloudRecording()` | `ExecutedResult` | Pause recording |
| `resumeCloudRecording()` | `ExecutedResult` | Resume recording |
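
A minimal sketch that records only while a task runs and stops the recording even if the task fails. `Recorder` and `recordWhile` are hypothetical names; the caller is assumed to be the host.

```typescript
// Assumption: hypothetical subset of RecordingClient.
interface Recorder {
  startCloudRecording(): Promise<unknown>;
  stopCloudRecording(): Promise<unknown>;
}

// Hypothetical helper: wraps a task in start/stop calls (host only).
async function recordWhile<T>(recorder: Recorder, task: () => Promise<T>): Promise<T> {
  await recorder.startCloudRecording();
  try {
    return await task();
  } finally {
    // Runs whether the task resolved or rejected.
    await recorder.stopCloudRecording();
  }
}
```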

### LiveTranscriptionClient

| Method | Parameters | Returns | Description |
|--------|------------|---------|-------------|
| `startLiveTranscription` | `()` | `ExecutedResult` | Start transcription |
| `stopLiveTranscription` | `()` | `ExecutedResult` | Stop transcription |
| `enableReceivingCaption` | `(enable)` | `ExecutedResult` | Enable/disable captions |
| `setSpokenLanguage` | `(language)` | `ExecutedResult` | Set spoken language |

### LiveStreamClient

| Method | Parameters | Returns | Description |
|--------|------------|---------|-------------|
| `startLiveStream` | `(url, key)` | `ExecutedResult` | Start streaming |
| `stopLiveStream` | `()` | `ExecutedResult` | Stop streaming |

### SubsessionClient

| Method | Parameters | Returns | Description |
|--------|------------|---------|-------------|
| `createSubsessions` | `(names)` | `ExecutedResult` | Create subsessions |
| `openSubsessions` | `(rooms)` | `ExecutedResult` | Open subsessions |
| `closeAllSubsessions` | `()` | `ExecutedResult` | Close all |
| `broadcast` | `(message)` | `ExecutedResult` | Broadcast message |
| `getSubsessionList` | `()` | `Subsession[]` | Get subsessions |
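
A minimal sketch of the create, open, broadcast sequence. `Subsessions` and `openRooms` are hypothetical names, and the rooms passed to `openSubsessions` come from `getSubsessionList`.

```typescript
// Hypothetical subset of SubsessionClient; R stands for Subsession.
interface Subsessions<R> {
  createSubsessions(names: string[]): Promise<unknown>;
  getSubsessionList(): R[];
  openSubsessions(rooms: R[]): Promise<unknown>;
  broadcast(message: string): Promise<unknown>;
}

// Hypothetical helper: creates and opens rooms, then sends a message to them.
async function openRooms<R>(client: Subsessions<R>, names: string[], greeting: string): Promise<R[]> {
  await client.createSubsessions(names);
  const rooms = client.getSubsessionList();
  await client.openSubsessions(rooms);
  await client.broadcast(greeting);
  return rooms;
}
```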

---

## Events Reference

### Session Events

| Event | Payload | Description |
|-------|---------|-------------|
| `connection-change` | `ConnectionChangePayload` | Connection state changed |
| `user-added` | `ParticipantPropertiesPayload[]` | Participant joined |
| `user-removed` | `ParticipantPropertiesPayload[]` | Participant left |
| `user-updated` | `ParticipantPropertiesPayload[]` | Participant updated |
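
A minimal sketch that keeps a local roster in sync with the three `user-*` events. `UserPatch`, `UserEventSource`, and `trackRoster` are hypothetical names; it is assumed that each payload item carries `userId` and may contain only some of the participant fields.

```typescript
// Assumption: payload items always include userId; other fields may be missing.
type UserPatch = { userId: number; displayName?: string; muted?: boolean };

// Assumption: hypothetical subset of VideoClient.
interface UserEventSource {
  on(event: string, callback: (payload: UserPatch[]) => void): void;
}

// Hypothetical helper: returns a map that the event handlers keep up to date.
function trackRoster(client: UserEventSource): Map<number, UserPatch> {
  const roster = new Map<number, UserPatch>();
  // Merge new fields over whatever is already known about each user.
  const merge = (users: UserPatch[]) =>
    users.forEach((u) => roster.set(u.userId, { ...roster.get(u.userId), ...u }));
  client.on('user-added', merge);
  client.on('user-updated', merge);
  client.on('user-removed', (users) => users.forEach((u) => roster.delete(u.userId)));
  return roster;
}
```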

### Video Events

| Event | Payload | Description |
|-------|---------|-------------|
| `peer-video-state-change` | `{action: 'Start'\|'Stop', userId}` | Peer video on/off |
| `video-active-change` | `{state: VideoActiveState, userId}` | Video stream changed |
| `video-capturing-change` | `{state: VideoCapturingState}` | Capture state changed |
| `video-dimension-change` | `{width, height, type}` | Video dimensions changed |
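
A minimal sketch of a `peer-video-state-change` handler that attaches and detaches remote video. `PeerVideoStream` and `peerVideoHandler` are hypothetical names, and it is assumed that the returned `VideoPlayer` is a DOM element the app appends and removes itself.

```typescript
// Assumption: hypothetical subset of Stream; P stands for VideoPlayer.
interface PeerVideoStream<P> {
  attachVideo(userId: number, quality: number): Promise<P>;
  detachVideo(userId: number): Promise<P | P[]>;
}

// Hypothetical factory: builds the event handler for a given container.
function peerVideoHandler<P extends { remove(): void }>(
  stream: PeerVideoStream<P>,
  container: { appendChild(player: P): unknown },
) {
  return async (payload: { action: 'Start' | 'Stop'; userId: number }): Promise<void> => {
    if (payload.action === 'Start') {
      // 2 is VideoQuality.Video_360P.
      container.appendChild(await stream.attachVideo(payload.userId, 2));
      return;
    }
    // detachVideo may resolve with one player or several.
    const detached = await stream.detachVideo(payload.userId);
    const players = Array.isArray(detached) ? detached : [detached];
    players.forEach((player) => player.remove());
  };
}
```

Register it with `client.on('peer-video-state-change', peerVideoHandler(stream, container))`.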

### Audio Events

| Event | Payload | Description |
|-------|---------|-------------|
| `current-audio-change` | `{action, source?, type?}` | Audio state changed |
| `active-speaker` | `ActiveSpeaker[]` | Active speakers |
| `host-ask-unmute-audio` | `{reason}` | Host asks unmute |
| `auto-play-audio-failed` | (none) | Auto-play blocked |
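
A minimal sketch of a `host-ask-unmute-audio` handler that unmutes only with the user's consent. `unmuteRequestHandler` and the `askUser` callback are hypothetical, and it is assumed that `unmuteAudio()` without `userId` targets the current user.

```typescript
// Hypothetical factory: askUser is an app-supplied confirmation prompt.
function unmuteRequestHandler(
  stream: { unmuteAudio(userId?: number): Promise<unknown> },
  askUser: (question: string) => Promise<boolean>,
) {
  return async (): Promise<void> => {
    if (await askUser('The host asked you to unmute. Unmute now?')) {
      // Assumption: no userId means the current user.
      await stream.unmuteAudio();
    }
  };
}
```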

### Screen Share Events

| Event | Payload | Description |
|-------|---------|-------------|
| `active-share-change` | `{state: 'Active'\|'Inactive', userId}` | Active share started or stopped |
| `peer-share-state-change` | `{action: 'Start'\|'Stop', userId}` | Peer share changed |
| `passively-stop-share` | `PassiveStopShareReason` | Share stopped passively |
| `share-content-dimension-change` | `{width, height, type}` | Share size changed |
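
A minimal sketch of an `active-share-change` handler that starts or stops viewing a share. `ShareViewStream` and `activeShareHandler` are hypothetical names; the canvas type is left generic.

```typescript
// Assumption: hypothetical subset of Stream; C stands for the canvas element.
interface ShareViewStream<C> {
  startShareView(canvas: C, userId: number): Promise<unknown>;
  stopShareView(): Promise<unknown>;
}

// Hypothetical factory: renders the active share into the given canvas.
function activeShareHandler<C>(stream: ShareViewStream<C>, canvas: C) {
  return async (payload: { state: 'Active' | 'Inactive'; userId: number }): Promise<void> => {
    if (payload.state === 'Active') {
      await stream.startShareView(canvas, payload.userId);
    } else {
      await stream.stopShareView();
    }
  };
}
```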

### Chat Events

| Event | Payload | Description |
|-------|---------|-------------|
| `chat-on-message` | `ChatMessage` | Message received |
| `chat-privilege-change` | `{chatPrivilege}` | Privilege changed |
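
A minimal sketch that collects incoming messages from `chat-on-message`. `collectChat` is a hypothetical name, and the `message` and `sender.name` fields are assumptions about `ChatMessage`.

```typescript
// Assumption: ChatMessage exposes these fields.
type IncomingChat = { message: string; sender: { name: string } };

// Hypothetical helper: returns an array that grows as messages arrive.
function collectChat(client: {
  on(event: 'chat-on-message', callback: (payload: IncomingChat) => void): void;
}): string[] {
  const lines: string[] = [];
  client.on('chat-on-message', (payload) => {
    lines.push(`${payload.sender.name}: ${payload.message}`);
  });
  return lines;
}
```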

### Command Channel Events

| Event | Payload | Description |
|-------|---------|-------------|
| `command-channel-message` | `{senderId, senderName, text, timestamp}` | Command received |
| `command-channel-status` | `ConnectionState` | Channel status changed |
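
The command channel carries plain text, so structured data needs an encoding. A minimal sketch using JSON; `AppCommand`, `sendCommand`, and `parseCommand` are hypothetical, and the `{ type, data }` shape is an app-level convention, not part of the SDK.

```typescript
// Assumption: app-defined message shape.
type AppCommand = { type: string; data?: unknown };

// Hypothetical helper: sends a command to all participants.
function sendCommand(channel: { send(text: string): Promise<unknown> }, command: AppCommand) {
  return channel.send(JSON.stringify(command));
}

// Hypothetical helper: decodes the text of a command-channel-message payload.
// Returns undefined for invalid JSON or a missing string `type`.
function parseCommand(text: string): AppCommand | undefined {
  try {
    const value = JSON.parse(text);
    return value && typeof value.type === 'string' ? value : undefined;
  } catch {
    return undefined;
  }
}
```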

### Recording Events

| Event | Payload | Description |
|-------|---------|-------------|
| `recording-change` | `{state: RecordingStatus}` | Recording state changed |
| `individual-recording-change` | `{state, userId?}` | Individual recording state changed |

### Transcription Events

| Event | Payload | Description |
|-------|---------|-------------|
| `caption-message` | `LiveTranscriptionMessage` | Caption received |
| `caption-status` | `{autoCaption, lang?, ...}` | Caption status changed |
| `caption-enable` | `boolean` | Caption enabled/disabled |
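
A minimal sketch that subscribes to `caption-message` before starting transcription. `startCaptions` is a hypothetical name; the payload's `done` field is `true` for final text and `false` for interim text.

```typescript
// Subset of the caption-message payload fields.
type CaptionPayload = { msgId: string; text: string; done: boolean };

// Hypothetical helper: resolves to a map of the final text per message ID.
async function startCaptions(
  client: { on(event: 'caption-message', callback: (payload: CaptionPayload) => void): void },
  transcription: { startLiveTranscription(): Promise<unknown> },
): Promise<Map<string, string>> {
  const captions = new Map<string, string>();
  // Only final captions are stored; interim results are skipped.
  client.on('caption-message', (payload) => {
    if (payload.done) {
      captions.set(payload.msgId, payload.text);
    }
  });
  await transcription.startLiveTranscription();
  return captions;
}
```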

### Media Events

| Event | Payload | Description |
|-------|---------|-------------|
| `device-change` | (none) | Device added/removed |
| `device-permission-change` | `{name, state}` | Permission changed |
| `network-quality-change` | `{level, type, userId}` | Network quality changed |
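
Since `device-change` has no payload, a handler has to re-read the device lists. A minimal sketch that falls back to another camera when the active one disappears; `CameraStream` and `recoverCamera` are hypothetical names, and the `deviceId` field on `MediaDevice` is an assumption.

```typescript
// Assumption: hypothetical subset of Stream; MediaDevice exposes deviceId.
interface CameraStream {
  getCameraList(): { deviceId: string }[];
  getActiveCamera(): string;
  switchCamera(cameraId: string): Promise<unknown>;
}

// Hypothetical helper: switches to the first camera if the active one is gone.
async function recoverCamera(stream: CameraStream): Promise<void> {
  const cameras = stream.getCameraList();
  const activeId = stream.getActiveCamera();
  const stillPresent = cameras.some((camera) => camera.deviceId === activeId);
  if (!stillPresent && cameras.length > 0) {
    await stream.switchCamera(cameras[0].deviceId);
  }
}
```

Register it with `client.on('device-change', () => recoverCamera(stream))`.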

---

## Error Types

```typescript
type ErrorTypes =
  | 'INVALID_OPERATION'       // Duplicated operation
  | 'INTERNAL_ERROR'          // Service unavailable
  | 'OPERATION_TIMEOUT'       // Timed out
  | 'INSUFFICIENT_PRIVILEGES' // Need host/manager
  | 'IMPROPER_MEETING_STATE'  // Not in meeting
  | 'INVALID_PARAMETERS'      // Wrong params
  | 'OPERATION_LOCKED';       // Property locked
```
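
A minimal sketch that retries only timeouts and rethrows every other error. `retryOnTimeout` is a hypothetical name, and it is assumed that a failed call rejects with an object whose `type` field is one of the values above.

```typescript
// Hypothetical helper: runs op up to `attempts` times while it keeps timing out.
async function retryOnTimeout<T>(op: () => Promise<T>, attempts = 3): Promise<T> {
  for (let attempt = 1; ; attempt++) {
    try {
      return await op();
    } catch (err) {
      // Assumption: rejections carry a `type` field holding an ErrorTypes value.
      const type = (err as { type?: string } | null | undefined)?.type;
      if (type !== 'OPERATION_TIMEOUT' || attempt >= attempts) throw err;
    }
  }
}
```

Errors such as `INSUFFICIENT_PRIVILEGES` or `INVALID_PARAMETERS` are not retried because repeating the same call would not fix them.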

---

## Related Documentation

- [Singleton Hierarchy](../concepts/singleton-hierarchy.md) - Navigation guide
- [SDK Architecture Pattern](../concepts/sdk-architecture-pattern.md) - Universal pattern
- [SKILL.md](../SKILL.md) - Main skill overview
