# Video SDK - Web

Build custom video experiences in the browser with Zoom Video SDK.

## Overview

The Zoom Video SDK for Web enables fully customized video applications using Zoom's infrastructure. You control the UI, branding, and user experience.

## Prerequisites

- Video SDK credentials (SDK Key and Secret) from [Marketplace](https://marketplace.zoom.us/) (sign-in required)
- Modern browser (Chrome, Firefox, Safari, Edge)
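
The SDK Key and Secret are used to sign the JWT passed to `join()` as `signature`. A minimal server-side sketch, assuming an HS256 token with the claims `app_key`, `tpc`, `role_type`, `version`, `iat`, and `exp` (check these against the official auth docs for your SDK version). `createSignature` and its parameters are hypothetical names.

```javascript
// Server-side only (Node.js): never ship the SDK Secret to the browser
const crypto = require('crypto');

// JSON-encode a value and convert it to a base64url JWT segment
const encodeSegment = (value) =>
  Buffer.from(JSON.stringify(value)).toString('base64url');

// Hypothetical helper; claim names are assumptions
function createSignature({ sdkKey, sdkSecret, topic, role = 0, ttlSeconds = 7200, now = Date.now() }) {
  const iat = Math.floor(now / 1000) - 30; // backdate slightly to tolerate clock skew
  const header = { alg: 'HS256', typ: 'JWT' };
  const payload = {
    app_key: sdkKey,
    tpc: topic,      // should match the topic passed to join()
    role_type: role, // 1 = host, 0 = participant
    version: 1,
    iat,
    exp: iat + ttlSeconds
  };

  const unsigned = `${encodeSegment(header)}.${encodeSegment(payload)}`;
  const mac = crypto.createHmac('sha256', sdkSecret).update(unsigned).digest('base64url');
  return `${unsigned}.${mac}`;
}
```

Expose this behind an authenticated endpoint and have the browser fetch a fresh signature before each join.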

## Installation

### NPM (Recommended)

```bash
npm install @zoom/videosdk
```

### CDN (Fallback Strategy)

> **Note**: Some networks/ad blockers can block `source.zoom.us`. Prefer allowlisting the domain in managed environments. If you need a fallback, consider mirroring/self-hosting only if permitted and you can keep versions in sync.

```bash
# Download SDK locally
curl "https://source.zoom.us/videosdk/zoom-video-1.12.0.min.js" -o public/js/zoom-video-sdk.min.js
```

```html
<!-- Use local copy instead of CDN -->
<script src="js/zoom-video-sdk.min.js"></script>
```

**Note:** Remember to update your local copy when new SDK versions are released.

## Quick Start

### NPM Usage (Bundler)

```javascript
import ZoomVideo from '@zoom/videosdk';

const client = ZoomVideo.createClient();
await client.init('en-US', 'Global', { patchJsMedia: true });
// topic: session name; signature: JWT generated on your server
await client.join(topic, signature, userName, password);

// CRITICAL: getMediaStream() ONLY works AFTER join()
const stream = client.getMediaStream();
await stream.startVideo();
await stream.startAudio();
```

### CDN Usage (No Bundler)

```javascript
// CDN exports as WebVideoSDK, NOT ZoomVideo
// Must use .default property
const ZoomVideo = WebVideoSDK.default;
const client = ZoomVideo.createClient();

await client.init('en-US', 'Global', { patchJsMedia: true });
await client.join(topic, signature, userName, password);

// CRITICAL: getMediaStream() ONLY works AFTER join()
const stream = client.getMediaStream();
await stream.startVideo();
await stream.startAudio();
```

### ES Module with CDN (Race Condition)

When using `<script type="module">` with CDN, the SDK may not be loaded yet:

```javascript
function waitForSDK(timeout = 10000) {
  return new Promise((resolve, reject) => {
    if (typeof WebVideoSDK !== 'undefined') {
      resolve();
      return;
    }
    const start = Date.now();
    const check = setInterval(() => {
      if (typeof WebVideoSDK !== 'undefined') {
        clearInterval(check);
        resolve();
      } else if (Date.now() - start > timeout) {
        clearInterval(check);
        reject(new Error('SDK failed to load'));
      }
    }, 100);
  });
}

// Usage
await waitForSDK();
const ZoomVideo = WebVideoSDK.default;
const client = ZoomVideo.createClient();
```

## SDK Lifecycle (CRITICAL ORDER)

The SDK has a strict lifecycle. Violating it causes **silent failures**.

```
1. Create client:     client = ZoomVideo.createClient()
2. Initialize:        await client.init('en-US', 'Global', options)
3. Join session:      await client.join(topic, signature, userName, password)
4. Get stream:        stream = client.getMediaStream()  ← ONLY AFTER JOIN
5. Start media:       await stream.startVideo() / await stream.startAudio()
```

**Common Mistake:**

```javascript
// ❌ WRONG: Getting stream before joining
const stream = client.getMediaStream();  // Returns undefined!
await client.join(...);

// ✅ CORRECT: Get stream after joining
await client.join(...);
const stream = client.getMediaStream();  // Works!
```
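
One way to make the wrong order impossible is to wrap all five steps in a single function, so no caller can reach `stream` before `join()` resolves. A minimal sketch: `startSession` is a hypothetical helper, and leaving the session when media fails to start is an assumed policy, not SDK behavior.

```javascript
// Hypothetical helper: runs the lifecycle steps in the required order
async function startSession(ZoomVideo, { topic, signature, userName, password }) {
  const client = ZoomVideo.createClient();
  await client.init('en-US', 'Global', { patchJsMedia: true });
  await client.join(topic, signature, userName, password);

  // Safe here: join() has resolved
  const stream = client.getMediaStream();

  try {
    await stream.startVideo();
    await stream.startAudio();
  } catch (error) {
    // Assumed policy: leave rather than stay joined without media
    await client.leave();
    throw error;
  }

  return { client, stream };
}
```

Passing `ZoomVideo` in as an argument lets the same function serve both the NPM import and `WebVideoSDK.default`.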

## Video Rendering Best Practices

These recommendations come up repeatedly in forum threads about high CPU usage, freezing, and Safari/Firefox rendering.

- Prefer a single shared rendering pipeline/control over one independent renderer per participant.
- Add videos incrementally and measure CPU/GPU usage.
- Degrade gracefully when `isSupportMultipleVideos()` is false (mobile Safari, lower-end devices).
- Consider lower quality subscriptions for non-active speakers.
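
The last two recommendations can be sketched as a planning step that decides which tiles to render and at what quality. `planVideoTiles` and `activeSpeakerId` are hypothetical names, and the 360p/180p split is an assumed policy you should tune after measuring.

```javascript
// Hypothetical helper: returns [{ userId, quality }] for the tiles worth rendering
function planVideoTiles(stream, users, activeSpeakerId, VideoQuality) {
  // Fall back to a single tile when gallery view is unsupported
  const limit = stream.isSupportMultipleVideos() ? stream.getMaxRenderableVideos() : 1;

  const withVideo = users.filter((user) => user.bVideoOn);

  // Put the active speaker first so the limit never cuts them off
  const ordered = [
    ...withVideo.filter((user) => user.userId === activeSpeakerId),
    ...withVideo.filter((user) => user.userId !== activeSpeakerId)
  ];

  return ordered.slice(0, limit).map((user) => ({
    userId: user.userId,
    // Assumed policy: 360p for the speaker, 180p for everyone else
    quality: user.userId === activeSpeakerId ? VideoQuality.Video_360P : VideoQuality.Video_180P
  }));
}
```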

## Key Features

### WebRTC Mode

Enable WebRTC mode for direct peer-to-peer streaming with HD video support:

```javascript
await client.init('en-US', 'Global', {
  patchJsMedia: true,
  webrtc: true  // Enable WebRTC mode
});
```

**Benefits:**
- Up to 1080p HD video
- Improved performance for direct streaming

### Virtual Backgrounds

**Check support before using:**

```javascript
const stream = client.getMediaStream();

// Always check support first
if (stream.isSupportVirtualBackground()) {
  // Each call below replaces the previous background; use the one you need

  // Blur background
  await stream.updateVirtualBackgroundImage('blur');
  
  // Custom image background
  await stream.updateVirtualBackgroundImage('https://example.com/bg.jpg');
  
  // Remove virtual background
  await stream.updateVirtualBackgroundImage(undefined);
} else {
  console.log('Virtual backgrounds not supported on this device');
}
```

### HD Video Resolution

#### Check HD Capability (IMPORTANT)

**Always check if HD is supported before enabling:**

```javascript
const stream = client.getMediaStream();

// Check if 720p is supported
const hdSupported = stream.isSupportHDVideo();
console.log('HD (720p) supported:', hdSupported);

// Get maximum video quality (returns VideoQuality enum)
const maxQuality = stream.getVideoMaxQuality();
// 0=90P, 1=180P, 2=360P, 3=720P, 4=1080P

// Check SharedArrayBuffer (required for HD)
const sabAvailable = typeof SharedArrayBuffer === 'function';
if (!sabAvailable) {
  console.warn('HD requires SharedArrayBuffer - enable COOP/COEP headers');
}
```

#### Enable HD Video

```javascript
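import { VideoQuality } from '@zoom/videosdk';

// Start video with HD quality (720p)
await stream.startVideo({ hd: true });

// Or start video with Full HD (1080p) instead
// await stream.startVideo({ hd: true, fullHd: true });

// Subscribe to a specific quality and append the returned element to your container
const element = await stream.attachVideo(userId, VideoQuality.Video_720P);
container.appendChild(element);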
```

#### Check Multiple Video Support

```javascript
// Check if gallery view is possible
const multipleVideosSupported = stream.isSupportMultipleVideos();

// Get max renderable videos
const maxRenderable = stream.getMaxRenderableVideos();
console.log('Can render up to', maxRenderable, 'videos');
```

#### Complete HD Detection Flow

```javascript
async function checkHDCapability(client) {
  // 1. Check SharedArrayBuffer
  const sabAvailable = typeof SharedArrayBuffer === 'function';
  
  // 2. Check system requirements
  const compatibility = ZoomVideo.checkSystemRequirements();
  
  // 3. Check feature requirements
  const features = ZoomVideo.checkFeatureRequirements();
  
  // 4. After joining, check stream capabilities
  const stream = client.getMediaStream();
  
  return {
    sharedArrayBuffer: sabAvailable,
    videoCompatible: compatibility.video,
    hdSupported: stream.isSupportHDVideo(),
    maxQuality: stream.getVideoMaxQuality(),
    maxRenderable: stream.getMaxRenderableVideos(),
    multipleVideos: stream.isSupportMultipleVideos(),
    virtualBackground: stream.isSupportVirtualBackground()
  };
}
```

**Resolution tiers:**
- 1:1 calls: Up to 1080p
- Small groups: Up to 720p
- Larger sessions: Adaptive

**Concurrent HD limits:**
- Max 2 concurrent 720p subscriptions
- Max 1 concurrent 1080p render
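
These limits can be enforced before calling `attachVideo()` by downgrading requests that exceed the budget. A minimal sketch, assuming that requests arrive sorted by priority; `capHdRequests` is a hypothetical helper.

```javascript
// Hypothetical helper: requests = [{ userId, quality }], highest priority first
function capHdRequests(requests, VideoQuality) {
  let fullHdLeft = 1;
  let hdLeft = 2;

  return requests.map(({ userId, quality }) => {
    let granted = quality;

    if (granted === VideoQuality.Video_1080P) {
      if (fullHdLeft > 0) fullHdLeft -= 1;
      else granted = VideoQuality.Video_720P; // 1080p slot taken, try 720p
    }

    if (granted === VideoQuality.Video_720P) {
      if (hdLeft > 0) hdLeft -= 1;
      else granted = VideoQuality.Video_360P; // 720p slots taken
    }

    return { userId, quality: granted };
  });
}
```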

### Rendering Modes

The SDK offers two media modes and two rendering targets:
- Media mode: WebAssembly (default) or WebRTC (direct streaming)
- Rendering target: canvas or video element

## Video Processor (Custom Effects)

The `VideoProcessor` class allows you to intercept and modify video frames before transmission. Use this for custom overlays, effects, face detection, and more.

### How It Works

1. Create a video processor worker script
2. Extend the `VideoProcessor` class inside it
3. Implement `processFrame()` to modify each frame
4. Draw the result to the output `OffscreenCanvas`

### Basic Example

```javascript
// video-processor-worker.js
class MyVideoProcessor extends VideoProcessor {
  constructor(port, options) {
    super(port, options);
  }

  processFrame(input, output) {
    const ctx = output.getContext('2d');
    
    // Draw original frame
    ctx.drawImage(input, 0, 0);
    
    // Add overlay (e.g., text, graphics)
    ctx.fillStyle = 'white';
    ctx.font = '24px Arial';
    ctx.fillText('Live', 20, 40);
    
    return true;
  }
}
```
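
The worker class does nothing until the main thread loads it into the media pipeline. A sketch of that wiring, assuming the stream exposes `createProcessor()`, `addProcessor()`, and `removeProcessor()`, and that the worker script ends with `registerProcessor('my-video-processor', MyVideoProcessor)`. Those calls and the option names are assumptions to confirm in the VideoProcessor API reference; `enableProcessor` and the processor name are hypothetical.

```javascript
// Main thread. Hypothetical helper; the three stream methods are assumed APIs
async function enableProcessor(stream, workerUrl) {
  const processor = await stream.createProcessor({
    name: 'my-video-processor', // should match the name registered in the worker
    type: 'video',
    url: workerUrl,
    options: {}
  });

  await stream.addProcessor(processor);

  // Return a function that removes the effect again
  return () => stream.removeProcessor(processor);
}
```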

### Face Detection with face-api.js

Combine VideoProcessor with face-api.js for face detection overlays:

```javascript
// video-processor-worker.js
import * as faceapi from 'face-api.js';

class FaceDetectionProcessor extends VideoProcessor {
  async processFrame(input, output) {
    const ctx = output.getContext('2d');
    
    // Draw original frame
    ctx.drawImage(input, 0, 0);
    
    // Detect faces
    const detections = await faceapi.detectAllFaces(input);
    
    // Draw bounding boxes
    detections.forEach(detection => {
      const box = detection.box;
      ctx.strokeStyle = '#00ff00';
      ctx.lineWidth = 2;
      ctx.strokeRect(box.x, box.y, box.width, box.height);
    });
    
    return true;
  }
}
```

### Use Cases

| Use Case | Description |
|----------|-------------|
| Face detection | Bounding boxes, landmarks |
| AR effects | Glasses, hats, masks |
| Beauty filters | Skin smoothing, color correction |
| Overlays | Text, logos, watermarks |
| Real-time translation | OCR + translation overlay |

### Resources

- **VideoProcessor API**: https://marketplacefront.zoom.us/sdk/custom/web/classes/VideoProcessor.html
- **Zoom Blog - AI Text Translation**: https://developers.zoom.us/blog/ai-text-translator-with-videosdk-share-processor/

## Video Rendering (CRITICAL - Event Driven)

The SDK is **event-driven**. You must listen for events and render/detach videos accordingly.

### Use `attachVideo()` NOT `renderVideo()`

`renderVideo()` is **deprecated**. Use `attachVideo()`, which returns a VideoPlayer element that you append to the DOM inside a `<video-player-container>` element.

```javascript
import { VideoQuality } from '@zoom/videosdk';

const stream = client.getMediaStream();

// Start your camera
await stream.startVideo();

// Attach your own video - returns a VideoPlayer element
const { userId } = client.getCurrentUserInfo();
const videoElement = await stream.attachVideo(userId, VideoQuality.Video_360P);

// Append to your container
document.getElementById('video-container').appendChild(videoElement);
```

### VideoQuality Enum

```javascript
import { VideoQuality } from '@zoom/videosdk';

VideoQuality.Video_90P   // 0
VideoQuality.Video_180P  // 1
VideoQuality.Video_360P  // 2 (recommended for most cases)
VideoQuality.Video_720P  // 3
VideoQuality.Video_1080P // 4
```

### Detach Video

```javascript
// Detach and remove from DOM
const elements = await stream.detachVideo(userId);
if (Array.isArray(elements)) {
  elements.forEach(e => e.remove());
} else {
  elements.remove();
}
```

### Required Events to Listen For

**You MUST listen to these events to properly render participant videos:**

```javascript
// When another participant's video state changes
client.on('peer-video-state-change', async (payload) => {
  const { action, userId } = payload;
  
  if (action === 'Start') {
    // Participant turned on video - attach it
    const element = await stream.attachVideo(userId, VideoQuality.Video_360P);
    container.appendChild(element);
  } else if (action === 'Stop') {
    // Participant turned off video - detach it and remove it from the DOM
    const elements = await stream.detachVideo(userId);
    [elements].flat().forEach(e => e.remove());
  }
});

// When participants join/leave
client.on('user-added', (payload) => {
  // New participant joined - check if their video is on
  const users = client.getAllUser();
  // Render videos for users with bVideoOn === true
});

client.on('user-removed', (payload) => {
  // Participant left - clean up their video element
  const { userId } = payload;
  stream.detachVideo(userId);
});

// Participant state updates (mute, video, etc)
client.on('user-updated', (payload) => {
  // Re-check participant states
  const users = client.getAllUser();
});
```

### Participant Properties

```javascript
const users = client.getAllUser();

users.forEach(user => {
  user.userId      // Unique user ID
  user.displayName // User's display name
  user.bVideoOn    // Boolean - is video enabled?
  user.muted       // Boolean - is audio muted?
  user.audio       // '' | 'computer' | 'phone'
});
```

### Complete React Pattern

```typescript
// When your video turns on
useEffect(() => {
  if (isVideoOn && stream && currentUserId) {
    const attach = async () => {
      const element = await stream.attachVideo(currentUserId, VideoQuality.Video_360P);
      containerRef.current?.appendChild(element);
    };
    attach();
  }
}, [isVideoOn, stream, currentUserId]);

// Listen for other participants
useEffect(() => {
  if (!client) return;
  
  const handleVideoChange = async (payload) => {
    const { action, userId } = payload;
    if (action === 'Start') {
      const element = await stream.attachVideo(userId, VideoQuality.Video_360P);
      // Append to appropriate container
    } else {
      await stream.detachVideo(userId);
    }
  };
  
  client.on('peer-video-state-change', handleVideoChange);
  return () => client.off('peer-video-state-change', handleVideoChange);
}, [client, stream]);
```

### Legacy: renderVideo (Deprecated)

> **Note**: `renderVideo()` is deprecated. Use `attachVideo()` instead.

If you must use canvas rendering:

### Canvas Must Exist in DOM

```javascript
// CORRECT: Canvas exists before rendering
const canvas = document.getElementById('my-canvas');  // Already in DOM
await stream.renderVideo(canvas, userId, 640, 360, 0, 0, 3);

// WRONG: Creating canvas but not adding to DOM
const canvas = document.createElement('canvas');
await stream.renderVideo(canvas, userId);  // Won't display!
```

### Use Single Rendering Control (IMPORTANT)

**For performance, use ONE shared rendering control for all video streams, NOT one control per video.**

```javascript
// CORRECT: Single video container for all participants
const videoContainer = document.getElementById('video-container');
const stream = client.getMediaStream();

// Render all participants to the same container
await stream.renderVideo(videoContainer, userId, width, height, x, y, quality);
```

```javascript
// WRONG: Creating separate controls per participant
// This degrades performance significantly!
participants.forEach(p => {
  const container = document.createElement('div');  // DON'T do this
  stream.renderVideo(container, p.id, ...);
});
```

**Why:**
- Multiple rendering controls consume excessive resources
- Performance degrades significantly with more participants
- Single control handles internal layout management efficiently
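
With one shared canvas, each participant needs its own `width`, `height`, `x`, and `y`. A minimal grid sketch; `computeGrid` and `renderGrid` are hypothetical helpers, and tiles are not aspect-ratio corrected.

```javascript
// Hypothetical helper: split the canvas into a near-square grid of equal tiles
function computeGrid(count, canvasWidth, canvasHeight) {
  if (count === 0) return [];

  const cols = Math.ceil(Math.sqrt(count));
  const rows = Math.ceil(count / cols);
  const width = Math.floor(canvasWidth / cols);
  const height = Math.floor(canvasHeight / rows);

  return Array.from({ length: count }, (_, i) => {
    const col = i % cols;
    const row = Math.floor(i / cols);
    return { width, height, x: col * width, y: row * height };
  });
}

// Hypothetical helper: render every user into their tile on the shared canvas
async function renderGrid(stream, canvas, userIds, quality) {
  const tiles = computeGrid(userIds.length, canvas.width, canvas.height);
  for (const [i, userId] of userIds.entries()) {
    const { width, height, x, y } = tiles[i];
    await stream.renderVideo(canvas, userId, width, height, x, y, quality);
  }
}
```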

## Peer Video on Mid-Session Join (IMPORTANT)

**Existing participants' videos won't auto-render when you join mid-session.**

You must manually iterate all users and attach their video:

```javascript
import { VideoQuality } from '@zoom/videosdk';

// After joining, render existing participants' videos
const renderExistingVideos = async () => {
  await new Promise(resolve => setTimeout(resolve, 500));
  
  const stream = client.getMediaStream();
  const users = client.getAllUser();
  const currentUserId = client.getCurrentUserInfo().userId;
  
  for (const user of users) {
    if (user.bVideoOn && user.userId !== currentUserId) {
      const element = await stream.attachVideo(user.userId, VideoQuality.Video_360P);
      document.getElementById(`video-${user.userId}`).appendChild(element);
    }
  }
};
```

**Key points:**
- Check `user.bVideoOn` to see if video is enabled
- Skip self (`client.getCurrentUserInfo().userId`)
- Wait ~500ms after `join()` resolves before rendering
- Use `attachVideo()` not `renderVideo()`
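
The one-off loop can race with `peer-video-state-change` and attach the same user twice. One alternative is a reconcile step that compares the videos currently attached with the ones that should be, so it is safe to call both after joining and from every event. This is a sketch of that swapped-in approach; `createVideoSync` is a hypothetical helper and a single shared `container` is assumed.

```javascript
// Hypothetical helper: returns a sync() function that is safe to call repeatedly
function createVideoSync(client, stream, container, quality) {
  const attached = new Set();
  let queue = Promise.resolve();

  async function reconcile() {
    const selfId = client.getCurrentUserInfo().userId;
    const wanted = new Set(
      client.getAllUser()
        .filter((user) => user.bVideoOn && user.userId !== selfId)
        .map((user) => user.userId)
    );

    // Remove videos for users who left or turned their camera off
    for (const userId of [...attached]) {
      if (!wanted.has(userId)) {
        attached.delete(userId);
        const elements = await stream.detachVideo(userId);
        [elements].flat().forEach((element) => element?.remove());
      }
    }

    // Attach videos that are on but not yet rendered
    for (const userId of wanted) {
      if (!attached.has(userId)) {
        const element = await stream.attachVideo(userId, quality);
        container.appendChild(element);
        attached.add(userId);
      }
    }
  }

  // Chain calls so two reconciles never overlap; a failed run doesn't block later ones
  return () => {
    queue = queue.catch(() => {}).then(reconcile);
    return queue;
  };
}
```

Call the returned function once after `join()` and register it for `peer-video-state-change`, `user-added`, and `user-removed`.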

## SharedArrayBuffer

For optimal performance, configure these headers on your server:

```
Cross-Origin-Opener-Policy: same-origin
Cross-Origin-Embedder-Policy: require-corp
```

**Note:** As of v1.11.2, SharedArrayBuffer is optional: the SDK runs without it, but features such as HD video still depend on it.
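
A minimal sketch of setting those headers and confirming they took effect, assuming an Express/Connect-style `(req, res, next)` server. Both function names are hypothetical.

```javascript
// Server: hypothetical middleware that opts the page into cross-origin isolation
function crossOriginIsolation(req, res, next) {
  res.setHeader('Cross-Origin-Opener-Policy', 'same-origin');
  res.setHeader('Cross-Origin-Embedder-Policy', 'require-corp');
  next();
}

// Browser: hypothetical check, true only when the page is isolated and SAB is exposed
function canUseSharedArrayBuffer(scope = globalThis) {
  return scope.crossOriginIsolated === true && typeof scope.SharedArrayBuffer === 'function';
}
```

With `require-corp`, cross-origin scripts and images load only if they are served with CORS or `Cross-Origin-Resource-Policy` headers, so recheck third-party assets after enabling it.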

## Event Handling (CRITICAL)

**The SDK is event-driven. You MUST listen for these events:**

```javascript
// Participant joined
client.on('user-added', (payload) => {
  console.log('User joined:', payload);
  // payload contains user info
});

// Participant left
client.on('user-removed', (payload) => {
  console.log('User left:', payload);
  // Clean up their video element
  stream.detachVideo(payload.userId);
});

// Participant state changed (mute, video, etc)
client.on('user-updated', (payload) => {
  console.log('User updated:', payload);
});

// CRITICAL: Other participant's video turned on/off
client.on('peer-video-state-change', async (payload) => {
  const { action, userId } = payload;
  // action: 'Start' | 'Stop'
  
  if (action === 'Start') {
    const element = await stream.attachVideo(userId, VideoQuality.Video_360P);
    // Append element to container
  } else {
    await stream.detachVideo(userId);
  }
});

// Connection state changed
client.on('connection-change', (payload) => {
  // payload.state: 'Connected' | 'Closed' | 'Reconnecting' | etc
});
```

### Event Cleanup

Always remove listeners when the component unmounts, passing `off()` the same function reference you passed to `on()`:

```javascript
// React pattern
useEffect(() => {
  const handler = (payload) => { /* ... */ };
  client.on('peer-video-state-change', handler);
  
  return () => {
    client.off('peer-video-state-change', handler);
  };
}, [client]);
```
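
When a component listens to several events, pairing each `on()` with its `off()` by hand is easy to get wrong. A small sketch of a hypothetical `subscribeAll` helper that registers a map of handlers and returns one cleanup function:

```javascript
// Hypothetical helper: handlers = { eventName: handlerFunction }
function subscribeAll(client, handlers) {
  const entries = Object.entries(handlers);
  entries.forEach(([event, handler]) => client.on(event, handler));

  // off() receives the exact references that were registered
  return () => {
    entries.forEach(([event, handler]) => client.off(event, handler));
  };
}
```

In React, return its result directly from the effect: `useEffect(() => subscribeAll(client, handlers), [client, handlers])`.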

## Common Tasks

### Start/Stop Video

```javascript
await stream.startVideo();
await stream.stopVideo();
```

### Start/Stop Audio

```javascript
await stream.startAudio();
await stream.muteAudio();
await stream.unmuteAudio();
await stream.stopAudio();
```

### Screen Sharing

#### Receive Screen Share

Listen for the `active-share-change` event and render the share when it becomes active:

```javascript
client.on('active-share-change', async (payload) => {
  const stream = client.getMediaStream();
  
  if (payload.state === 'Active') {
    // Add small delay to ensure DOM element exists
    await new Promise(resolve => setTimeout(resolve, 100));
    
    // Check if should use video element or canvas
    if (stream.isStartShareScreenWithVideoElement()) {
      const video = document.getElementById('share-video');
      await stream.startShareView(video as unknown as HTMLCanvasElement, payload.userId);
    } else {
      const canvas = document.getElementById('share-canvas');
      await stream.startShareView(canvas, payload.userId);
    }
  } else if (payload.state === 'Inactive') {
    await stream.stopShareView();
  }
});
```

#### Send Screen Share

Check whether the SDK expects a video or canvas element before starting:

```javascript
const stream = client.getMediaStream();

// Check which element type to use
if (stream.isStartShareScreenWithVideoElement()) {
  // Use video element
  const video = document.getElementById('share-video');
  await stream.startShareScreen(video as unknown as HTMLCanvasElement);
} else {
  // Use canvas element
  const canvas = document.getElementById('share-canvas');
  await stream.startShareScreen(canvas);
}
```

#### Stop Screen Share

```javascript
await stream.stopShareScreen();
```

#### Type Casting Workaround

SDK types expect `HTMLCanvasElement` even for video elements. Cast when needed:

```typescript
// When using HTMLVideoElement where SDK expects HTMLCanvasElement
const video = document.getElementById('share-video') as HTMLVideoElement;
await stream.startShareView(video as unknown as HTMLCanvasElement, userId);
```

## Host vs Participant

```javascript
// Leave session (others stay)
await client.leave();

// End session for ALL participants (host only)
await client.leave(true);
```

## Chat Implementation

### Initialize Chat

```javascript
const chatClient = client.getChatClient();

// Wait for chat to be ready
chatClient.on('chat-on', () => {
  console.log('Chat is ready');
});
```

### Send Message

```javascript
// Send to everyone
await chatClient.send('Hello, everyone!');

// Send to specific user
await chatClient.sendToUser(userId, 'Private message');
```

### Receive Messages

```javascript
chatClient.on('chat-on-message', (payload) => {
  const { message, sender, timestamp } = payload;
  console.log(`${sender.name}: ${message}`);
});
```

## Error Handling

### Common Join Errors

| Error | Cause | Solution |
|-------|-------|----------|
| `Invalid signature` | JWT expired or malformed | Generate new signature |
| `Session does not exist` | Host hasn't started yet | Show "waiting" message, retry |
| `Permission denied` | User denied camera/mic | Request permission again |
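
The first row can often be caught before calling `join()` by reading the JWT's `exp` claim. A minimal sketch: `needsNewSignature` and the 60-second margin are hypothetical, and it only decodes the token, it does not verify the signature.

```javascript
// Hypothetical helper: true if the JWT is malformed, expired, or about to expire
function needsNewSignature(signature, now = Date.now(), marginSeconds = 60) {
  try {
    // Convert the base64url payload segment to padded base64 for atob()
    const base64 = signature.split('.')[1].replace(/-/g, '+').replace(/_/g, '/');
    const padded = base64.padEnd(Math.ceil(base64.length / 4) * 4, '=');
    const { exp } = JSON.parse(atob(padded));

    // exp is in seconds since the epoch
    return typeof exp !== 'number' || exp - marginSeconds <= now / 1000;
  } catch {
    return true; // undecodable token
  }
}
```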

### Example Error Handler

```javascript
try {
  await client.join(topic, signature, userName, password);
} catch (error) {
  if (error.reason?.includes('signature')) {
    // Regenerate signature and retry
  } else if (error.reason?.includes('Session')) {
    // Show "Waiting for host..." and poll
  } else if (error.reason?.includes('Permission')) {
    // Guide user to enable permissions
  }
  console.error('Join failed:', error);
}
```
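
The retry branches in that handler could be filled in as follows. This sketch reuses the same `reason` substring checks; `joinWithRetry`, `fetchSignature`, `onWaiting`, and the exponential backoff values are hypothetical.

```javascript
const sleep = (ms) => new Promise((resolve) => setTimeout(resolve, ms));

// Hypothetical helper: fetchSignature(topic) asks your server for a fresh JWT
async function joinWithRetry(
  client,
  { topic, userName, password },
  fetchSignature,
  { maxAttempts = 5, baseDelayMs = 1000, onWaiting = () => {} } = {}
) {
  let signature = await fetchSignature(topic);

  for (let attempt = 1; ; attempt++) {
    try {
      await client.join(topic, signature, userName, password);
      return;
    } catch (error) {
      const reason = error.reason ?? '';
      const badSignature = reason.includes('signature');
      const notStarted = reason.includes('Session');

      // Other errors (e.g. permissions) need user action, so don't retry them
      if ((!badSignature && !notStarted) || attempt >= maxAttempts) throw error;

      if (badSignature) {
        signature = await fetchSignature(topic);
      } else {
        onWaiting(attempt); // e.g. show "Waiting for host..."
        await sleep(baseDelayMs * 2 ** (attempt - 1)); // delay doubles each attempt
      }
    }
  }
}
```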

## Recording (Host Only)

Only the host (role 1 in the signature JWT) can start or stop recording:

```javascript
const recordingClient = client.getRecordingClient();

// Start cloud recording
await recordingClient.startCloudRecording();

// Stop recording
await recordingClient.stopCloudRecording();

// Listen for recording status changes
client.on('recording-change', (payload) => {
  console.log('Recording status:', payload.status);
});
```

## Live Transcription

```javascript
const transcriptionClient = client.getLiveTranscriptionClient();

// Start live transcription
await transcriptionClient.startLiveTranscription();

// Stop live transcription
await transcriptionClient.stopLiveTranscription();

// Listen for captions
client.on('caption-message', (payload) => {
  console.log(`${payload.displayName}: ${payload.text}`);
});
```

## Device Selection

```javascript
// Get available devices
const devices = await ZoomVideo.getDevices();
console.log('Cameras:', devices.cameras);
console.log('Microphones:', devices.microphones);
console.log('Speakers:', devices.speakers);

// Get currently active devices
const stream = client.getMediaStream();
const activeCamera = stream.getActiveCamera();
const activeMic = stream.getActiveMicrophone();
const activeSpeaker = stream.getActiveSpeaker();

// Switch devices
await stream.switchCamera(deviceId);
await stream.switchMicrophone(deviceId);
await stream.switchSpeaker(deviceId);
```

## Network Quality

Monitor network quality in real-time:

```javascript
client.on('network-quality-change', (payload) => {
  // payload.type = 'uplink' or 'downlink'
  // payload.level = 0-5 (5 is best)
  
  if (payload.level < 2) {
    console.warn(`Poor ${payload.type} network quality: ${payload.level}`);
  }
});
```
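
Beyond logging, the downlink level can drive the quality you subscribe at. A minimal sketch; `createDownlinkHandler`, `onChange`, and the level thresholds are hypothetical choices.

```javascript
// Hypothetical helper: calls onChange(quality) only when the target quality changes
function createDownlinkHandler(VideoQuality, onChange) {
  let current = null;

  return (payload) => {
    // Ignore uplink events
    if (payload.type !== 'downlink') return;

    // Example thresholds: 4-5 -> 720p, 2-3 -> 360p, 0-1 -> 180p
    let next = VideoQuality.Video_180P;
    if (payload.level >= 4) next = VideoQuality.Video_720P;
    else if (payload.level >= 2) next = VideoQuality.Video_360P;

    if (next !== current) {
      current = next;
      onChange(next);
    }
  };
}
```

Register the returned function with `client.on('network-quality-change', handler)` and re-subscribe in `onChange`.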

## File Sharing

```javascript
const chatClient = client.getChatClient();

// Send file to everyone (receiverId = 0)
await chatClient.sendFile(file, 0);

// Send file to specific user
await chatClient.sendFile(file, userId);
```

## Breakout Rooms (Subsessions)

Video SDK uses "Subsessions" instead of native breakout rooms:

```javascript
const subsessionClient = client.getSubsessionClient();

// Create subsessions
const roomNames = ['Room 1', 'Room 2', 'Room 3'];
await subsessionClient.createSubsessions(roomNames);

// Open subsessions
const rooms = subsessionClient.getSubsessionList();
await subsessionClient.openSubsessions(rooms);

// Broadcast message to all rooms
await subsessionClient.broadcast('Please return to main session in 5 minutes');

// Close all subsessions
await subsessionClient.closeAllSubsessions();
```

## Reactions via Command Channel

Use the command channel for custom messages like reactions:

```javascript
const commandClient = client.getCommandClient();

// Send reaction
const reaction = { type: 'reaction', emoji: '👍' };
await commandClient.send(JSON.stringify(reaction));

// Receive reactions
client.on('command-channel-message', (payload) => {
  try {
    const data = JSON.parse(payload.text);
    if (data.type === 'reaction') {
      console.log(`${payload.senderName} reacted with ${data.emoji}`);
    }
  } catch (e) {
    console.log('Non-JSON message:', payload.text);
  }
});
```

## CORS Errors (Telemetry)

**CORS errors to `log-external-gateway.zoom.us` are harmless.**

These are caused by COOP/COEP headers blocking telemetry requests. They don't affect SDK functionality.

```
// These console errors can be safely ignored:
// Access to fetch at 'https://log-external-gateway.zoom.us/...' has been blocked by CORS policy
```

## Resources

- **Official docs**: https://developers.zoom.us/docs/video-sdk/web/
- **API Reference**: https://marketplacefront.zoom.us/sdk/custom/web/modules.html
- **Sample app**: https://github.com/zoom/videosdk-web-sample

## Host Participant Management

```javascript
const stream = client.getMediaStream();

// Mute all participants
await stream.muteAllAudio();

// Mute/unmute specific participant
await stream.muteAudio(userId);
await stream.unmuteAudio(userId);

// Remove participant (host only)
await client.removeUser(userId);

// Transfer host
await client.makeHost(userId);

// Make co-host
await client.makeManager(userId);
```

## Mirror Self View

```javascript
const stream = client.getMediaStream();

// Toggle mirror (useful for self-view)
await stream.mirrorVideo(true);   // Enable mirror
await stream.mirrorVideo(false);  // Disable mirror
```

## Share Screen with Audio

```javascript
const stream = client.getMediaStream();
const shareElement = document.getElementById('share-element');

// Share with system audio
await stream.startShareScreen(shareElement, {
  secondaryAudio: true
});
```

## Troubleshooting

### "ZoomVideo is not defined" / "WebVideoSDK is not defined"

**Causes:**
1. Ad blocker blocking `source.zoom.us` CDN
2. ES module loading before SDK script

**Solutions:**
1. Allowlist `source.zoom.us` in your environment, or use a permitted fallback (mirror/self-host) if you can keep versions in sync
2. Call the `waitForSDK()` helper (see ES Module with CDN) before creating the client

### Camera/Microphone Not Working

**Causes:**
1. Browser permission denied
2. Device in use by another app
3. No hardware available

**Solutions:**
1. Check browser permissions (Settings → Privacy → Camera/Microphone)
2. Close other apps using the device
3. Confirm a device is connected, or try a different browser
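
The three causes map to standard `getUserMedia()` error names, so a quick probe outside the SDK can tell them apart. A minimal sketch; `diagnoseMediaAccess` and its return strings are hypothetical.

```javascript
// Hypothetical helper: briefly opens camera + mic and reports the likely cause
async function diagnoseMediaAccess(mediaDevices = navigator.mediaDevices) {
  try {
    const probe = await mediaDevices.getUserMedia({ audio: true, video: true });
    // Release the devices so the SDK can open them
    probe.getTracks().forEach((track) => track.stop());
    return 'ok';
  } catch (error) {
    switch (error.name) {
      case 'NotAllowedError':
        return 'permission-denied';
      case 'NotReadableError':
        return 'device-busy'; // often another app holds the device
      case 'NotFoundError':
        return 'no-hardware';
      default:
        return 'unknown';
    }
  }
}
```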

### Video Not Displaying (Silent Failure)

**Cause:** Called `getMediaStream()` before `join()` completed

**Solution:** Follow the SDK lifecycle order exactly (see SDK Lifecycle section)

### CORS Error on Signature Endpoint

**Cause:** The frontend calls a backend on a different origin, or an HTTPS frontend calls an HTTP backend (blocked as mixed content)

**Solutions:**
1. Use nginx proxy to same origin (recommended)
2. Configure CORS on backend with explicit origins
3. Ensure both frontend and backend use HTTPS
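
For option 2, a minimal sketch of an explicit-origin allowlist, assuming an Express/Connect-style server and a JSON `POST` signature endpoint. `allowOrigins` and the example origin are hypothetical.

```javascript
// Hypothetical middleware factory: only listed origins receive CORS headers
function allowOrigins(origins) {
  const allowed = new Set(origins);

  return (req, res, next) => {
    const { origin } = req.headers;
    res.setHeader('Vary', 'Origin'); // the response differs per origin, so caches must key on it

    if (allowed.has(origin)) {
      res.setHeader('Access-Control-Allow-Origin', origin);
      res.setHeader('Access-Control-Allow-Methods', 'POST');
      res.setHeader('Access-Control-Allow-Headers', 'Content-Type');
    }

    // Answer preflight requests without reaching the route handler
    if (req.method === 'OPTIONS') {
      res.statusCode = 204;
      res.end();
      return;
    }

    next();
  };
}
```

Usage in Express would look like `app.use(allowOrigins(['https://app.example.com']))`.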

### Browser Compatibility

| Feature | Chrome | Firefox | Safari | Edge |
|---------|--------|---------|--------|------|
| Video | ✅ 80+ | ✅ 75+ | ✅ 14+ | ✅ 80+ |
| Audio | ✅ 80+ | ✅ 75+ | ✅ 14+ | ✅ 80+ |
| Screen Share | ✅ 80+ | ✅ 75+ | ⚠️ 15+ | ✅ 80+ |
| Virtual BG | ✅ 80+ | ✅ 90+ | ❌ | ✅ 80+ |

**Safari Notes:**
- Virtual background not supported
- Screen sharing requires macOS 15+
