# Common Issues and Solutions

## Quick Diagnostic Checklist

When something isn't working, run through this checklist:

1. **SDK Lifecycle**: Did you follow `createClient() → init() → join() → getMediaStream()`?
2. **Stream Timing**: Did you call `getMediaStream()` AFTER `join()` completed?
3. **Event Listeners**: Are you listening for `peer-video-state-change`?
4. **attachVideo vs renderVideo**: Are you using `attachVideo()` (not deprecated `renderVideo()`)?
5. **Browser Permissions**: Did the user grant camera/microphone access?
6. **Browser Compatibility**: Is the browser supported (Chrome 80+, Firefox 75+, Safari 14+)?
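
Items 1 to 3 come down to call order. A minimal sketch of that order, assuming `init('en-US', 'Global')` and `join(topic, token, userName, password)` match the SDK version you ship; `startSession` and `onPeerVideo` are hypothetical names:

```javascript
// Sketch only: the init() and join() argument lists are assumptions to confirm
// against your SDK version. startSession and onPeerVideo are hypothetical names.
async function startSession(ZoomVideo, { topic, token, userName, password }, onPeerVideo) {
  const client = ZoomVideo.createClient();
  await client.init('en-US', 'Global');
  await client.join(topic, token, userName, password);

  // The stream is only available once join() has resolved.
  const stream = client.getMediaStream();

  // Hand the stream to the handler so it never uses a stale or undefined one.
  client.on('peer-video-state-change', (payload) => onPeerVideo(payload, stream));

  return { client, stream };
}
```

Returning `client` and `stream` together keeps callers from reaching for the stream before the join has finished.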

---

## Most Common Issues

### 1. getMediaStream() Returns undefined

**Symptom**: `client.getMediaStream()` returns `undefined` or `null`

**Cause**: Called before `join()` completed

**Solution**:
```javascript
// WRONG
const stream = client.getMediaStream();  // undefined!
await client.join(...);

// CORRECT
await client.join(...);
const stream = client.getMediaStream();  // Works!
```

### 2. Video Not Displaying

**Symptom**: The video element is created but renders black or empty

**Causes**:
1. Not listening for the `peer-video-state-change` event
2. Using the deprecated `renderVideo()` instead of `attachVideo()`
3. Not appending the element returned by `attachVideo()` to the DOM

**Solution**:
```javascript
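import { VideoQuality } from '@zoom/videosdk';

// SDK video elements are mounted inside a <video-player-container>
const container = document.querySelector('video-player-container');

// 1. Use attachVideo(), not renderVideo()
const videoElement = await stream.attachVideo(userId, VideoQuality.Video_360P);

// 2. Append the returned element to the DOM
container.appendChild(videoElement);

// 3. Attach and detach as peers start and stop their video
client.on('peer-video-state-change', async (payload) => {
  if (payload.action === 'Start') {
    const element = await stream.attachVideo(payload.userId, VideoQuality.Video_360P);
    container.appendChild(element);
  } else {
    // Remove the detached element(s) so no empty tile is left behind
    const detached = await stream.detachVideo(payload.userId);
    [].concat(detached).forEach((element) => element?.remove());
  }
});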
```

### 3. Other Participants' Video Not Showing on Mid-Session Join

**Symptom**: After joining mid-session, you see your own video but not other participants'

**Cause**: Videos that were already on before you joined are not rendered automatically

**Solution**:
```javascript
// After joining, manually render existing participants
async function renderExistingParticipants() {
  await new Promise(resolve => setTimeout(resolve, 500));
  
  const users = client.getAllUser();
  const currentUserId = client.getCurrentUserInfo().userId;
  
  for (const user of users) {
    if (user.bVideoOn && user.userId !== currentUserId) {
      const element = await stream.attachVideo(user.userId, VideoQuality.Video_360P);
      document.getElementById(`video-${user.userId}`).appendChild(element);
    }
  }
}
```

### 4. "ZoomVideo is not defined" or "WebVideoSDK is not defined"

**Symptom**: The SDK global is not available when your code runs

**Causes**:
1. A network policy or ad blocker is blocking the `source.zoom.us` CDN
2. Your ES module runs before the SDK script has finished loading

**Solutions**:

**Solution 1 - Use a permitted fallback copy**:
```bash
# If your environment blocks `source.zoom.us`, you can mirror/self-host as a fallback
# only if permitted and you can keep versions in sync with the SDK you target.
curl "https://source.zoom.us/videosdk/zoom-video-2.3.12.min.js" -o public/js/zoom-video-sdk.min.js
```

```html
<script src="js/zoom-video-sdk.min.js"></script>
```

**Solution 2 - Wait for SDK to load**:
```javascript
function waitForSDK(timeout = 10000) {
  return new Promise((resolve, reject) => {
    if (typeof WebVideoSDK !== 'undefined') {
      resolve();
      return;
    }
    const start = Date.now();
    const check = setInterval(() => {
      if (typeof WebVideoSDK !== 'undefined') {
        clearInterval(check);
        resolve();
      } else if (Date.now() - start > timeout) {
        clearInterval(check);
        reject(new Error('SDK failed to load'));
      }
    }, 100);
  });
}

await waitForSDK();
const ZoomVideo = WebVideoSDK.default;
```

### 5. CDN exports WebVideoSDK.default, not ZoomVideo

**Symptom**: `ZoomVideo.createClient()` fails when the SDK is loaded from the CDN

**Cause**: The CDN build exposes a `WebVideoSDK` global, not `ZoomVideo`; the client factory is on `WebVideoSDK.default`

**Solution**:
```javascript
// Use ONE of these; declaring both redefines ZoomVideo.

// NPM
// import ZoomVideo from '@zoom/videosdk';

// CDN
const ZoomVideo = WebVideoSDK.default;  // Note: .default!

const client = ZoomVideo.createClient();
```

### 6. Join Fails with "Invalid signature"

**Symptom**: `join()` rejects with an invalid signature error

**Causes**:
1. The JWT has expired (check the `exp` claim)
2. The JWT is malformed
3. The JWT was signed with the wrong SDK key or secret
4. The topic passed to `join()` doesn't match the JWT `tpc` claim

**Solution**:
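1. Generate the JWT on the server so the SDK secret never reaches the browser
2. Check the JWT expiration (typically 24h)
3. Verify the topic passed to `join()` matches the JWT `tpc` value exactly
4. Verify the SDK key and secret are correct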
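
The expiry, format, and topic checks can be done by decoding the token payload. A minimal sketch, assuming a standard three-segment JWT with `exp` in seconds; `diagnoseJwt` is a hypothetical helper, and it does not verify the signature, so a wrong key or secret still has to be checked on the server:

```javascript
// Hypothetical debugging helper: decodes the payload only, does NOT verify the signature.
function diagnoseJwt(token, topic, nowSeconds = Math.floor(Date.now() / 1000)) {
  const parts = token.split('.');
  if (parts.length !== 3) return ['malformed'];

  let claims;
  try {
    // Convert base64url to base64, then decode the bytes as UTF-8 JSON.
    const base64 = parts[1].replace(/-/g, '+').replace(/_/g, '/');
    const bytes = Uint8Array.from(atob(base64), (char) => char.charCodeAt(0));
    claims = JSON.parse(new TextDecoder().decode(bytes));
  } catch {
    return ['malformed'];
  }

  const problems = [];
  // exp is assumed to be seconds since the Unix epoch.
  if (typeof claims?.exp !== 'number' || claims.exp <= nowSeconds) problems.push('expired');
  if (claims?.tpc !== topic) problems.push('topic-mismatch');
  return problems;
}
```

An empty array means the claims look consistent, which points to the key or secret as the remaining suspect.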

### 7. Camera/Microphone Permission Denied

**Symptom**: `startVideo()` or `startAudio()` fails

**Cause**: The user (or browser policy) denied camera or microphone access

**Solution**:
```javascript
// Catch the failure and tell the user how to recover
try {
  await stream.startVideo();
} catch (error) {
  if (error.type === 'INSUFFICIENT_PRIVILEGES') {
    // Permission denied - guide user
    alert('Please allow camera access in browser settings');
  } else {
    // Don't swallow unrelated failures
    throw error;
  }
}
```
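
You can also probe permissions before touching the SDK, using the browser's own `getUserMedia()` rather than a Zoom API. A minimal sketch; `preflightMedia` and its return strings are hypothetical:

```javascript
// Hypothetical preflight using the standard browser API, independent of the Zoom SDK.
async function preflightMedia(mediaDevices = navigator.mediaDevices) {
  try {
    const probe = await mediaDevices.getUserMedia({ audio: true, video: true });
    // Release the devices so the SDK can open them afterwards.
    probe.getTracks().forEach((track) => track.stop());
    return 'granted';
  } catch (error) {
    if (error.name === 'NotAllowedError') return 'denied';       // permission refused
    if (error.name === 'NotFoundError') return 'no-device';      // no matching camera or mic
    if (error.name === 'NotReadableError') return 'unreadable';  // hardware or OS error, e.g. device in use
    throw error;
  }
}
```

Running this before `join()` lets you show a specific message instead of a generic failure.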

### 8. HD Video Not Working

**Symptom**: Video quality stays at 360p despite `{ hd: true }`

**Causes**:
1. `SharedArrayBuffer` is not available (the page is not cross-origin isolated)
2. The browser doesn't support HD
3. Network conditions force a lower resolution

**Solution**:
```javascript
// Check HD support
if (stream.isSupportHDVideo()) {
  await stream.startVideo({ hd: true });
} else {
  console.warn('HD not supported');
  await stream.startVideo();
}

// Check SharedArrayBuffer
const sabAvailable = typeof SharedArrayBuffer === 'function';
if (!sabAvailable) {
  console.warn('SharedArrayBuffer not available - add COOP/COEP headers');
}
```

**Server Headers for SharedArrayBuffer**:
```text
Cross-Origin-Opener-Policy: same-origin
Cross-Origin-Embedder-Policy: require-corp
```
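
These headers must be on the response that serves the HTML page. A minimal sketch, assuming a Node server with Express-style `(req, res, next)` middleware; `crossOriginIsolation` is a hypothetical name:

```javascript
// Hypothetical middleware; assumes an Express-style (req, res, next) signature.
function crossOriginIsolation(req, res, next) {
  res.setHeader('Cross-Origin-Opener-Policy', 'same-origin');
  res.setHeader('Cross-Origin-Embedder-Policy', 'require-corp');
  next();
}
```

Register it before your static file handler (for example `app.use(crossOriginIsolation)`), then check that `window.crossOriginIsolated` is `true` in the browser console. The page must also be served from a secure context (HTTPS or localhost).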

### 9. Screen Share Element Type Error

**Symptom**: `startShareScreen()` fails or shows nothing

**Cause**: Passing the wrong element type (`<video>` vs `<canvas>`) for the current browser

**Solution**:
```javascript
// Check which element type to use
if (stream.isStartShareScreenWithVideoElement()) {
  const video = document.getElementById('share-video');
  await stream.startShareScreen(video as unknown as HTMLCanvasElement);
} else {
  const canvas = document.getElementById('share-canvas');
  await stream.startShareScreen(canvas);
}
```

### 10. CORS Error to log-external-gateway.zoom.us

**Symptom**: The console shows CORS errors for requests to Zoom's telemetry endpoint

**Cause**: COOP/COEP headers block the telemetry requests

**Impact**: None on session or media functionality

**Solution**: Ignore these errors; they only affect telemetry.

---

## Error Types Reference

| Error Type | Meaning | Common Cause |
|------------|---------|--------------|
| `INVALID_OPERATION` | Duplicated operation | Calling the same method twice |
| `INTERNAL_ERROR` | Service unavailable | Network issues |
| `OPERATION_TIMEOUT` | Operation timed out | Slow connection |
| `INSUFFICIENT_PRIVILEGES` | Caller lacks the required privilege | Action needs the host or manager role |
| `IMPROPER_MEETING_STATE` | Not in a session | Method called at the wrong lifecycle stage |
| `INVALID_PARAMETERS` | Invalid arguments | Bad user ID or other argument |
| `OPERATION_LOCKED` | Property is locked | Feature disabled |
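
Only the network-related types are worth retrying; the others need a code or permission change. A minimal sketch, assuming rejected SDK calls carry the name in `error.type` and treating `INTERNAL_ERROR` and `OPERATION_TIMEOUT` as transient; `withRetry` and its defaults are hypothetical:

```javascript
// Assumption: these two types are transient; everything else fails immediately.
const TRANSIENT_ERRORS = new Set(['INTERNAL_ERROR', 'OPERATION_TIMEOUT']);

// Hypothetical helper: retries an async operation with a linearly growing delay.
async function withRetry(operation, { attempts = 3, delayMs = 1000 } = {}) {
  for (let attempt = 1; ; attempt++) {
    try {
      return await operation();
    } catch (error) {
      if (!TRANSIENT_ERRORS.has(error?.type) || attempt >= attempts) throw error;
      await new Promise((resolve) => setTimeout(resolve, delayMs * attempt));
    }
  }
}
```

Usage: `await withRetry(() => stream.startVideo())`.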

---

## Browser-Specific Issues

### Safari

| Issue | Solution |
|-------|----------|
| Virtual background not supported (including blur) | Hide the option or use another browser |
| Screen sharing requires macOS 15+ | Use Chrome/Firefox |
| Some audio issues | Enable `patchJsMedia: true` |
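
A minimal sketch of both Safari workarounds, assuming `patchJsMedia` is passed in the third argument of `init()` and that `isSupportVirtualBackground()` exists on the stream in your SDK version; the helper names are hypothetical:

```javascript
// Assumption: patchJsMedia belongs in the options object (third argument) of init().
async function initWithMediaPatch(client) {
  await client.init('en-US', 'Global', { patchJsMedia: true });
}

// Assumption: isSupportVirtualBackground() is available after join().
// Hides the control when the current browser cannot use the feature.
function syncBackgroundControl(stream, button) {
  button.hidden = !stream.isSupportVirtualBackground();
}
```

Asking the SDK about support avoids user-agent sniffing and covers older Firefox versions with the same check.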

### Firefox

| Issue | Solution |
|-------|----------|
| Virtual background requires 90+ | Update Firefox |
| Some WebRTC issues | Use Chrome if critical |

### Mobile Browsers

| Issue | Solution |
|-------|----------|
| Limited screen sharing support | Share from a desktop browser |
| Performance issues | Request a lower video quality |
| Camera switching | Use `MobileVideoFacingMode` enum |
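
A minimal sketch of front/back switching, assuming `stream.switchCamera()` accepts the enum's `User` and `Environment` values and that video started on the front camera; `createCameraToggle` is a hypothetical helper:

```javascript
// Hypothetical helper. Assumes switchCamera() accepts MobileVideoFacingMode values
// and that capture began on the front-facing (User) camera.
function createCameraToggle(stream, MobileVideoFacingMode) {
  let facing = MobileVideoFacingMode.User;

  return async function toggleCamera() {
    const next = facing === MobileVideoFacingMode.User
      ? MobileVideoFacingMode.Environment
      : MobileVideoFacingMode.User;
    await stream.switchCamera(next);
    // Only record the change once the switch has succeeded.
    facing = next;
    return facing;
  };
}
```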

---

## Debugging Tips

### 1. Enable SDK Logging

```javascript
const loggerClient = client.getLoggerClient({
  level: 'debug'
});
```

### 2. Check Event Flow

```javascript
// Log the key connection, participant, and video events
['connection-change', 'user-added', 'user-removed', 'peer-video-state-change'].forEach(event => {
  client.on(event, (payload) => {
    console.log(`Event: ${event}`, payload);
  });
});
```

### 3. Check Participant State

```javascript
const users = client.getAllUser();
console.table(users.map(u => ({
  userId: u.userId,
  name: u.displayName,
  videoOn: u.bVideoOn,
  muted: u.muted,
  audio: u.audio
})));
```

### 4. Check Stream State

```javascript
console.log('Active camera:', stream.getActiveCamera());
console.log('Active mic:', stream.getActiveMicrophone());
console.log('Capturing video:', stream.isCapturingVideo());
console.log('Audio muted:', stream.isAudioMuted());
console.log('HD supported:', stream.isSupportHDVideo());
console.log('Max quality:', stream.getVideoMaxQuality());
```

---

## Real-World Integration Pitfalls (Custom Waiting Room Flows)

These issues came up in production-style flows that transfer a customer from a waiting session to the main session.

### A) Joined, but no audio/video works on Firefox

**Symptom**: The session joins, but audio and video are intermittent or blank.

**Cause**: CSP blocks WebAssembly execution used by `js_media.min.js`.

**Fix**: Ensure CSP `script-src` includes:

```text
'wasm-unsafe-eval' 'unsafe-eval'
```

Also keep required Zoom domains in `script-src` and allow `worker-src blob:`.
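
A minimal sketch that assembles those two directives into a header value. `buildCsp` is hypothetical, `'self'` is an assumption, and the origin list is incomplete: fill in every Zoom domain your integration needs and merge in your other directives.

```javascript
// Hypothetical helper covering only script-src and worker-src.
// 'self' and the origin list are assumptions; extend them for your app.
function buildCsp(zoomScriptOrigins) {
  const directives = {
    'script-src': ["'self'", "'wasm-unsafe-eval'", "'unsafe-eval'", ...zoomScriptOrigins],
    'worker-src': ["'self'", 'blob:'],
  };
  return Object.entries(directives)
    .map(([name, sources]) => `${name} ${sources.join(' ')}`)
    .join('; ');
}

const csp = buildCsp(['https://source.zoom.us']);
// script-src 'self' 'wasm-unsafe-eval' 'unsafe-eval' https://source.zoom.us; worker-src 'self' blob:
```

Send the result as the `Content-Security-Policy` response header. Keyword sources keep their single quotes; schemes such as `blob:` do not take them.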

### B) Transfer works, but customer remote video never appears

**Symptom**: The customer reaches the main session but does not see the advisor's video.

**Likely causes**:
1. The advisor is not publishing video (`bVideoOn` is false)
2. Events fire before listeners are ready during the waiting-to-main rejoin
3. `attachVideo()` is called before the remote stream is ready

**Fix pattern**:
- Bind listeners once and gate logic by current session mode.
- On main join, do both:
  - immediate `getAllUser()` render pass
  - short retry/poll window for late stream availability
- Handle `peer-video-state-change`, `user-added`, and `user-updated`.
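
The fix pattern can be sketched as follows, assuming the same `client` instance is reused across the waiting and main sessions. `createMainRenderer`, `mount`, and the retry defaults are hypothetical:

```javascript
// Hypothetical renderer. `mount(userId, element)` places the element in your layout.
function createMainRenderer(client, quality, mount) {
  let mode = 'waiting';
  const attached = new Set();

  async function attach(userId) {
    if (mode !== 'main' || attached.has(userId)) return;
    if (userId === client.getCurrentUserInfo().userId) return;
    attached.add(userId); // reserve first so overlapping passes skip this user
    try {
      mount(userId, await client.getMediaStream().attachVideo(userId, quality));
    } catch {
      attached.delete(userId); // attach failed; a later pass retries
    }
  }

  async function renderPass() {
    if (mode !== 'main') return;
    for (const user of client.getAllUser()) {
      if (user.bVideoOn) await attach(user.userId);
    }
  }

  // Bound once; every handler is gated by the current mode.
  client.on('peer-video-state-change', async ({ action, userId }) => {
    if (action === 'Start') {
      await attach(userId);
    } else if (attached.delete(userId)) {
      const detached = await client.getMediaStream().detachVideo(userId);
      [].concat(detached).forEach((element) => element?.remove());
    }
  });
  client.on('user-added', renderPass);
  client.on('user-updated', renderPass);

  return {
    async onMainJoined({ retries = 5, intervalMs = 500 } = {}) {
      mode = 'main';
      await renderPass(); // immediate pass
      for (let i = 0; i < retries; i++) {
        await new Promise((resolve) => setTimeout(resolve, intervalMs));
        await renderPass(); // short window for late streams
      }
    },
    onMainLeft() {
      mode = 'waiting';
      attached.clear();
    },
  };
}
```

The `attached` set makes every pass idempotent, so events and the poll can overlap without mounting the same user twice.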

### C) Self video appears at wrong page position

**Symptom**: Self video renders far down the page instead of in its tile.

**Cause**: The container's CSS or DOM structure doesn't match the elements the SDK inserts.

**Fix**:
- Use `video-player-container` for SDK video mounts.
- Ensure child elements are explicitly sized:

```css
video-player-container video-player,
video-player-container canvas,
video-player-container video {
  width: 100%;
  height: 100%;
  display: block;
}
```
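
A minimal sketch of the DOM side, which makes sure the element from `attachVideo()` always lands in a `video-player-container` inside the intended tile. `mountVideo` and the inline sizing are assumptions; the tile itself still needs an explicit height for percentage sizes to take effect.

```javascript
// Hypothetical helper: reuses or creates the container inside the given tile.
function mountVideo(tile, element) {
  let container = tile.querySelector('video-player-container');
  if (!container) {
    container = tile.ownerDocument.createElement('video-player-container');
    // Assumed sizing: fill the tile instead of flowing inline.
    Object.assign(container.style, { display: 'block', width: '100%', height: '100%' });
    tile.appendChild(container);
  }
  container.appendChild(element);
  return container;
}
```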

### D) Command channel transfer message is "missed"

**Symptom**: Admit is clicked, but the customer does not transfer.

**Cause**: The command channel does not replay history. If the customer had not finished joining the waiting session when the message was sent, they never receive it.

**Fix**:
- Keep transfer state on the backend and let the customer fetch transfer details after joining.
- Consider a one-time transfer lookup when the customer joins the waiting session, as a guard against this race.
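
A minimal sketch of the race guard. Commands arrive on the `command-channel-message` event with a `text` field. The `/api/transfers/:id` endpoint, the `{ type, details }` message shape, and the helper names are hypothetical:

```javascript
// Hypothetical guard: whichever path delivers the transfer first wins.
function createTransferGuard(client, transfer, fetchImpl = fetch) {
  let started = false;

  function runOnce(details) {
    if (started || !details) return;
    started = true;
    transfer(details);
  }

  // Live path. The payload carries the command string in `text`.
  function onCommand({ text }) {
    let message;
    try {
      message = JSON.parse(text);
    } catch {
      return; // not one of our JSON commands
    }
    if (message?.type === 'transfer') runOnce(message.details);
  }

  // Catch-up path. Hypothetical endpoint; assumed to return a non-2xx status when nothing is pending.
  return async function onWaitingJoined(customerId) {
    client.getCommandClient(); // activates the command channel; must be after join
    client.on('command-channel-message', onCommand); // listeners must also be registered after join
    const response = await fetchImpl(`/api/transfers/${encodeURIComponent(customerId)}`);
    if (response.ok) runOnce(await response.json());
  };
}
```

Call the returned function right after the waiting-session `join()` resolves: an earlier admit is found by the lookup, and a later one arrives over the channel.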

### E) Repeated CORS errors to `log-external-gateway.zoom.us`

**Symptom**: The console fills with repeated CORS 531 errors.

**Impact**: Usually telemetry-only; does not block the session or its media.

**Action**: Treat as noise unless accompanied by actual join or media API failures.

---

## Related Documentation

- [SDK Architecture Pattern](../concepts/sdk-architecture-pattern.md) - Lifecycle order
- [Video Rendering](../examples/video-rendering.md) - attachVideo patterns
- [Event Handling](../examples/event-handling.md) - Required events
- [SKILL.md](../SKILL.md) - Quick reference
