# Video SDK Windows 5-Minute Preflight Runbook

Work through this checklist before deep debugging.

## Skill Doc Standard Note

- The skill entrypoint is `SKILL.md`.
- This runbook is an operational convention (recommended), not a required skill file.
- SDK/API names can change between versions; validate current names against the official docs or `raw-docs/` before release.

## 1) Confirm Integration Surface

- Confirm this is a Video SDK custom session flow for Windows (not Meeting SDK).
- Verify that UI and application state are driven by session events, not meeting semantics.
- On wrapper platforms, check that state stays synchronized across the JS/native bridge.

## 2) Confirm Required Credentials

- Video SDK app credentials (SDK Key/Secret) are stored server-side.
- The session JWT is generated by the backend.
- Session fields (`sessionName`, `userName`, role type) are resolved before join.

## 3) Confirm Lifecycle Order

1. Initialize the SDK client/context and register event listeners.
2. Fetch the session token generated by the backend.
3. Join the session and establish media streams.
4. Handle participant, media, and control events while the session is active.
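
One way to catch ordering bugs early is a small guard that rejects out-of-order steps. This is a sketch of the idea, not SDK code; the class and step names are hypothetical.

```python
class LifecycleOrderError(RuntimeError):
    """Raised when a lifecycle step runs out of order."""


class LifecycleGuard:
    # Hypothetical step names that mirror the order in this runbook.
    STEPS = ("init_sdk", "register_listeners", "fetch_token", "join_session")

    def __init__(self):
        self._done = 0  # number of steps completed so far

    def advance(self, step):
        # Accept only the next expected step; reject skips and repeats.
        if self._done >= len(self.STEPS):
            raise LifecycleOrderError(f"already in session, got {step}")
        expected = self.STEPS[self._done]
        if step != expected:
            raise LifecycleOrderError(f"expected {expected}, got {step}")
        self._done += 1

    @property
    def in_session(self):
        # True once every step, including join, has been recorded.
        return self._done == len(self.STEPS)
```

Registering listeners before join matters because events fired during join would otherwise have no handler.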

## 4) Confirm Event/State Handling

- Key participant state by user ID and session ID.
- Reconcile subscribe/unsubscribe transitions for video, audio, and share streams.
- Treat reconnect and device-change events as first-class state transitions.
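
A minimal sketch of this state model, assuming the app receives a current roster of user IDs after a reconnect. The class and handler names are hypothetical and would be called from the real SDK callbacks.

```python
class SessionState:
    """Hypothetical app-side state; not an SDK type."""

    def __init__(self):
        self.subscriptions = {}  # (session_id, user_id) -> set of stream kinds
        self.devices = {}        # device kind -> active device ID

    def on_user_join(self, session_id, user_id):
        self.subscriptions.setdefault((session_id, user_id), set())

    def on_user_leave(self, session_id, user_id):
        # Dropping the key also drops that user's subscriptions.
        self.subscriptions.pop((session_id, user_id), None)

    def on_subscribe(self, session_id, user_id, stream):
        self.subscriptions.setdefault((session_id, user_id), set()).add(stream)

    def on_unsubscribe(self, session_id, user_id, stream):
        # discard() makes a duplicate or late unsubscribe harmless.
        self.subscriptions.get((session_id, user_id), set()).discard(stream)

    def on_reconnect(self, session_id, roster):
        """Sync with the roster (assumed input); return streams to restore."""
        roster = set(roster)
        stale = [key for key in self.subscriptions
                 if key[0] == session_id and key[1] not in roster]
        for key in stale:
            del self.subscriptions[key]
        for user_id in roster:
            self.on_user_join(session_id, user_id)
        return sorted(
            (user_id, stream)
            for (sid, user_id), streams in self.subscriptions.items()
            if sid == session_id
            for stream in streams
        )

    def on_device_change(self, kind, device_id):
        # Record the device and report whether it actually changed.
        changed = self.devices.get(kind) != device_id
        self.devices[kind] = device_id
        return changed
```

Idempotent handlers keep state consistent when an event arrives twice or after the user has already left.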

## 5) Confirm Cleanup + Upgrade Posture

- Leave or end the session, then release helper and client resources.
- Remove listeners to avoid duplicate callbacks on rejoin.
- Re-check SDK version compatibility before deploying updates.
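
The cleanup steps can be sketched as scoped teardown, where each undo action is registered up front or right after its setup step. `FakeClient` and its methods are hypothetical stand-ins, not the SDK API, and the sketch assumes `leave` completes synchronously.

```python
from contextlib import ExitStack, contextmanager


class FakeClient:
    """Hypothetical stand-in that records calls; not the SDK API."""

    def __init__(self):
        self.listeners = []
        self.calls = []

    def add_listener(self, listener):
        self.listeners.append(listener)
        self.calls.append("add_listener")

    def remove_listener(self, listener):
        self.listeners.remove(listener)
        self.calls.append("remove_listener")

    def join(self):
        self.calls.append("join")

    def leave(self):
        self.calls.append("leave")

    def release(self):
        self.calls.append("release")


@contextmanager
def joined_session(client, listener):
    # ExitStack runs callbacks in reverse order, even if the body raises:
    # leave, then remove_listener, then release.
    with ExitStack() as cleanup:
        cleanup.callback(client.release)
        client.add_listener(listener)
        cleanup.callback(client.remove_listener, listener)
        client.join()
        cleanup.callback(client.leave)  # assumption: leave is synchronous
        yield client
```

In a native C++ client, RAII guards give the same reverse-order teardown. If leave is confirmed through a callback, keep the listener registered until that callback fires.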

## 6) Quick Probes

- Token issuance and the join flow succeed end to end at least once.
- Audio/video publish and subscribe operations complete with the expected callbacks.
- Leave/rejoin works without leaking listeners or stream state.
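
The leave/rejoin probe can be sketched as a loop that expects exactly one callback per event and no streams left after leave. `FakeApp` and `rejoin_probe` are hypothetical; a real probe would drive the app's own join and leave paths.

```python
class FakeApp:
    """Hypothetical app under test; cleans_up=False simulates a leak."""

    def __init__(self, cleans_up):
        self.cleans_up = cleans_up
        self.listeners = []
        self.streams = set()

    def join(self, listener):
        self.listeners.append(listener)
        self.streams.add("video")

    def emit(self, event):
        for listener in list(self.listeners):
            listener(event)

    def leave(self):
        if self.cleans_up:
            self.listeners.clear()
            self.streams.clear()


def rejoin_probe(app, cycles=3):
    """Return a list of problems; an empty list means the probe passed."""
    problems = []
    received = []  # shared across cycles so leaked listeners add duplicates
    for cycle in range(1, cycles + 1):
        received.clear()
        app.join(received.append)
        app.emit("probe")
        if len(received) != 1:
            problems.append(f"cycle {cycle}: {len(received)} callbacks")
        app.leave()
        if app.streams:
            problems.append(f"cycle {cycle}: streams left after leave")
    return problems
```

A leaked listener only shows up from the second cycle, so run at least two.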

## 7) Fast Decision Tree

- Join fails immediately -> invalid/expired token or session field mismatch.
- Media state stuck -> listener binding or registration-order issue, or permission/device problem.
- Inconsistent behavior after update -> wrapper/native SDK version mismatch.
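
For the immediate join failure branch, decoding the token payload can separate an expired token from a session field mismatch. A minimal sketch; the function name is hypothetical, and carrying the session name in a `tpc` claim is an assumption to confirm against the current docs.

```python
import base64
import json
import time


def diagnose_join_failure(token, session_name, now=None):
    """Hypothetical triage helper; does NOT verify the signature."""
    parts = token.split(".")
    if len(parts) != 3:
        return ["malformed token"]
    try:
        # Restore the base64 padding that JWT encoding strips.
        padded = parts[1] + "=" * (-len(parts[1]) % 4)
        claims = json.loads(base64.urlsafe_b64decode(padded))
    except ValueError:  # covers base64, Unicode, and JSON decode errors
        return ["malformed token"]
    if not isinstance(claims, dict):
        return ["malformed token"]

    findings = []
    now = time.time() if now is None else now
    exp = claims.get("exp")
    if not isinstance(exp, (int, float)) or exp <= now:
        findings.append("token expired or missing exp")
    # Assumption: the session name is carried in the "tpc" claim.
    if claims.get("tpc") != session_name:
        findings.append("session name mismatch")
    return findings
```

An empty result does not prove the token is valid, since a token signed with the wrong secret would still decode cleanly.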

## 8) Source Checkpoints

### Official docs

- https://developers.zoom.us/docs/video-sdk/windows/
- https://marketplacefront.zoom.us/sdk/custom/windows/

### Raw docs in repo

- `raw-docs/developers.zoom.us/docs/video-sdk/windows/`
- `raw-docs/marketplacefront.zoom.us/sdk/video-sdk/windows/`
