---
name: video-sdk/windows
description: "Zoom Video SDK for Windows - C++ integration for video sessions, raw audio/video capture, screen sharing, recording, and real-time communication"
user-invocable: false
triggers:
  - "video sdk windows"
  - "windows video sdk"
  - "video sdk raw data windows"
  - "windows custom video"
  - "c++ video sdk"
---

# Zoom Video SDK - Windows Development

Expert guidance for developing with the Zoom Video SDK on Windows. This SDK enables custom video applications, raw media capture/injection, cloud recording, live streaming, and real-time transcription on Windows platforms.

- **Official Documentation**: https://developers.zoom.us/docs/video-sdk/windows/
- **API Reference**: https://marketplacefront.zoom.us/sdk/custom/windows/
- **Sample Repository**: https://github.com/zoom/videosdk-windows-rawdata-sample

## Quick Links

**New to Video SDK? Follow this path:**

1. **[SDK Architecture Pattern](concepts/sdk-architecture-pattern.md)** - Universal 3-step pattern for ANY feature
2. **[Session Join Pattern](examples/session-join-pattern.md)** - Complete working code to join a session
3. **[Windows Message Loop](troubleshooting/windows-message-loop.md)** - **CRITICAL**: Fix callbacks not firing
4. **[Video Rendering](examples/video-rendering.md)** - Display video with Canvas API

**Reference:**
- **[Singleton Hierarchy](concepts/singleton-hierarchy.md)** - 5-level SDK navigation map
- **[API Reference](references/windows-reference.md)** - Methods, error codes, timing rules
- **[Delegate Methods](references/delegate-methods.md)** - All 80+ callback methods
- **[Sample Applications](references/samples.md)** - Official samples guide
- **[windows.md](windows.md)** - Secondary overview doc (pointer-style)
- **[SKILL.md](SKILL.md)** - Complete documentation navigation

**Having issues?**
- Callbacks not firing → [Windows Message Loop](troubleshooting/windows-message-loop.md)
- Build errors → [Build Errors Guide](troubleshooting/build-errors.md)
- Video subscribe fails → [Video Rendering](examples/video-rendering.md) (subscribe in `onUserVideoStatusChanged`)
- Quick diagnostics → [Common Issues](troubleshooting/common-issues.md)

**Building a Custom UI?**
- [Canvas vs Raw Data](concepts/canvas-vs-raw-data.md) - Choose your rendering approach
- [Raw Video Capture](examples/raw-video-capture.md) - YUV420 frame processing

## SDK Overview

The Zoom Video SDK for Windows is a C++ library that provides:
- **Session Management**: Join/leave video SDK sessions
- **Raw Data Access**: Capture raw audio/video frames (YUV420, PCM)
- **Raw Data Injection**: Send custom audio/video into sessions
- **Screen Sharing**: Share screens or inject custom share sources
- **Cloud Recording**: Record sessions to Zoom cloud
- **Live Streaming**: Stream to RTMP endpoints (YouTube, etc.)
- **Chat & Commands**: In-session messaging and command channels
- **Live Transcription**: Real-time speech-to-text
- **Subsessions**: Breakout room support
- **Whiteboard**: Collaborative whiteboard features
- **Annotations**: Screen share annotations
- **C# Integration**: C++/CLI wrapper for .NET applications

## Prerequisites

### System Requirements

- **OS**: Windows 10 (1903 or later) or Windows 11
- **Architecture**: x64 (recommended), x86, or ARM64
- **Visual Studio**: 2019 or 2022 (Community, Professional, or Enterprise)
- **Windows SDK**: 10.0.19041.0 or later
- **.NET Framework**: 4.8 or later (for C# applications)

### Visual Studio Workloads

Install these workloads via Visual Studio Installer:

1. **Desktop development with C++**
   - MSVC v142 or v143 compiler
   - Windows 10/11 SDK
   - C++ CMake tools (optional)

2. **.NET desktop development** (for C# applications)
   - .NET Framework 4.8 targeting pack
   - C++/CLI support

## Quick Start

### C++ Application

```cpp
#include <windows.h>
#include "zoom_video_sdk_api.h"
#include "zoom_video_sdk_interface.h"
#include "zoom_video_sdk_delegate_interface.h"

USING_ZOOM_VIDEO_SDK_NAMESPACE

// 1. Create SDK object
IZoomVideoSDK* video_sdk_obj = CreateZoomVideoSDKObj();

// 2. Initialize
ZoomVideoSDKInitParams init_params;
init_params.domain = L"https://zoom.us";
init_params.enableLog = true;
init_params.logFilePrefix = L"zoom_win_video";
init_params.videoRawDataMemoryMode = ZoomVideoSDKRawDataMemoryModeHeap;
init_params.shareRawDataMemoryMode = ZoomVideoSDKRawDataMemoryModeHeap;
init_params.audioRawDataMemoryMode = ZoomVideoSDKRawDataMemoryModeHeap;

ZoomVideoSDKErrors err = video_sdk_obj->initialize(init_params);

// 3. Add event listener
video_sdk_obj->addListener(myDelegate);

// 4. Join session (IMPORTANT: set audioOption.connect = false)
ZoomVideoSDKSessionContext session_context;
session_context.sessionName = L"my-session";
session_context.userName = L"Windows User";
session_context.token = L"your-jwt-token";
session_context.videoOption.localVideoOn = false;
session_context.audioOption.connect = false;  // Connect audio after join
session_context.audioOption.mute = true;

IZoomVideoSDKSession* session = video_sdk_obj->joinSession(session_context);

// 5. CRITICAL: Add Windows message pump for callbacks to work
bool running = true;
while (running) {
    // Process Windows messages (required for SDK callbacks)
    MSG msg;
    while (PeekMessage(&msg, NULL, 0, 0, PM_REMOVE)) {
        TranslateMessage(&msg);
        DispatchMessage(&msg);
    }
    
    // Your application logic here
    Sleep(10);
}
```

### C# Application

```csharp
// ZoomSDKManager is exposed by the C++/CLI wrapper, not by the native SDK headers
using ZoomVideoSDK;

var sdkManager = new ZoomSDKManager();
sdkManager.Initialize();
sdkManager.JoinSession("my-session", "jwt-token", "User Name", "");
```

## Key Features

| Feature | Description |
|---------|-------------|
| **Session Management** | Join, leave, and manage video sessions |
| **Raw Video (YUV I420)** | Capture and inject raw video frames |
| **Raw Audio (PCM)** | Capture and inject raw audio data |
| **Screen Sharing** | Share screens or custom content |
| **Cloud Recording** | Record sessions to Zoom cloud |
| **Live Streaming** | Stream to RTMP endpoints |
| **Chat** | Send/receive chat messages |
| **Command Channel** | Custom command messaging |
| **Live Transcription** | Real-time speech-to-text |
| **C# Support** | .NET Framework integration via a C++/CLI wrapper |

## Sample Applications

**Official Repository**: https://github.com/zoom/videosdk-windows-rawdata-sample

| Sample | Description |
|--------|-------------|
| VSDK_SkeletonDemo | Minimal session join - **start here** |
| VSDK_getRawVideo | Capture YUV420 video frames |
| VSDK_getRawAudio | Capture PCM audio |
| VSDK_sendRawVideo | Inject custom video (virtual camera) |
| VSDK_sendRawAudio | Inject custom audio (virtual mic) |
| VSDK_CloudRecording | Cloud recording control |
| VSDK_CommandChannel | Custom command messaging |
| VSDK_TranscriptionAndTranslation | Live captions |

**See complete guide**: [Sample Applications Reference](references/samples.md)

## Critical Gotchas and Best Practices

### ⚠️ CRITICAL: Windows Message Pump Required

**The #1 issue that causes session joins to hang with no callbacks:**

Every Windows application that uses the Zoom Video SDK **MUST** process Windows messages. The SDK relies on them to deliver callbacks such as `onSessionJoin()` and `onError()`.

**Problem**: Without a message pump, `joinSession()` appears to succeed but callbacks never fire.

**Solution**: Add this to your main loop:

```cpp
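while (running) {
    // REQUIRED: Process Windows messages
    MSG msg;
    while (PeekMessage(&msg, NULL, 0, 0, PM_REMOVE)) {
        if (msg.message == WM_QUIT) {
            running = false;  // Honor PostQuitMessage() so the loop can exit
            break;
        }
        TranslateMessage(&msg);
        DispatchMessage(&msg);
    }
    
    // Your application logic
    Sleep(10);
}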
```

**Applies to**:
- Console applications (no automatic message pump)
- Custom main loops
- Applications that don't use standard WinMain/WndProc

**GUI applications** that use WinMain with a standard message loop already pump messages.
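
A silent hang is easier to diagnose if the wait for `onSessionJoin()` has a deadline. Here is a minimal sketch, assuming your delegate sets a flag when the join completes. `PumpUntil` is a hypothetical helper, not an SDK function, and the message pump is passed in as a callable so the timing logic stays separate from Win32.

```cpp
#include <cassert>
#include <chrono>
#include <functional>
#include <thread>

// Hypothetical helper: pump messages until isDone() is true or the timeout expires.
// pumpOnce should drain the queue (the PeekMessage/DispatchMessage loop).
bool PumpUntil(const std::function<void()>& pumpOnce,
               const std::function<bool()>& isDone,
               std::chrono::milliseconds timeout) {
    assert(pumpOnce && isDone);
    const auto deadline = std::chrono::steady_clock::now() + timeout;
    while (std::chrono::steady_clock::now() < deadline) {
        pumpOnce();                 // Gives pending callbacks a chance to run
        if (isDone()) {
            return true;            // e.g. onSessionJoin() set the flag
        }
        std::this_thread::sleep_for(std::chrono::milliseconds(10));
    }
    return false;                   // Timed out: report it instead of hanging
}
```

If this returns `false`, log the timeout along with anything `onError()` reported.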

### Audio Connection Strategy

**Best Practice**: Set `audioOption.connect = false` when joining, then connect audio in the `onSessionJoin()` callback.

```cpp
// During join
session_context.audioOption.connect = false;  // Don't connect yet
session_context.audioOption.mute = true;

// In onSessionJoin() callback
void onSessionJoin() override {
    IZoomVideoSDKAudioHelper* audioHelper = video_sdk_obj->getAudioHelper();
    if (audioHelper) {
        audioHelper->startAudio();  // Connect now
    }
}
```

**Why**: This pattern is used in all official Zoom samples. It separates session join from audio initialization for better reliability and error handling.

### All Delegate Callbacks Must Be Implemented

The `IZoomVideoSDKDelegate` interface has 70+ pure virtual methods. **ALL must be implemented**, even if empty:

```cpp
// Required even if you don't use them
void onProxyDetectComplete() override {}
void onUserWhiteboardShareStatusChanged(IZoomVideoSDKUser*, IZoomVideoSDKWhiteboardHelper*) override {}
// ... etc
```

**Tip**: Check the SDK version's `zoom_video_sdk_delegate_interface.h` for the complete list. The interface changes between SDK versions.
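
One way to contain the boilerplate is to put every empty override in a single base class and derive your real delegates from it. This sketch uses `ISessionEvents`, a hypothetical three-method stand-in for `IZoomVideoSDKDelegate`; `SessionEventsBase` and `AppEvents` are also illustrative names.

```cpp
#include <type_traits>

// Hypothetical stand-in for IZoomVideoSDKDelegate (the real one is much larger)
class ISessionEvents {
public:
    virtual ~ISessionEvents() = default;
    virtual void onSessionJoin() = 0;
    virtual void onSessionLeave() = 0;
    virtual void onProxyDetectComplete() = 0;
};

// Base class: every pure virtual method gets an empty body, in one place
class SessionEventsBase : public ISessionEvents {
public:
    void onSessionJoin() override {}
    void onSessionLeave() override {}
    void onProxyDetectComplete() override {}
};

// Fails at compile time if the interface gains a method that is not stubbed above
static_assert(!std::is_abstract<SessionEventsBase>::value,
              "Add the missing delegate stubs to SessionEventsBase");

// Application delegate: override only the callbacks you need
class AppEvents : public SessionEventsBase {
public:
    void onSessionJoin() override { joined = true; }
    void onSessionLeave() override { joined = false; }
    bool joined = false;
};
```

With this layout, an SDK upgrade that adds callbacks should only require new stubs in the base class.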

### Memory Mode for Raw Data

Always use heap mode for raw data memory:

```cpp
init_params.videoRawDataMemoryMode = ZoomVideoSDKRawDataMemoryModeHeap;
init_params.shareRawDataMemoryMode = ZoomVideoSDKRawDataMemoryModeHeap;
init_params.audioRawDataMemoryMode = ZoomVideoSDKRawDataMemoryModeHeap;
```

Stack mode can cause issues with large video frames.
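
To get a feel for how large those frames are, this sketch computes the size of an I420 frame, assuming tightly packed planes with no row padding. `I420FrameBytes` is a hypothetical helper, and it does not describe how the SDK allocates memory internally.

```cpp
#include <cstddef>

// Hypothetical helper: bytes in a tightly packed I420 frame.
// Y is full resolution; U and V are each half width and half height (rounded up).
constexpr std::size_t I420FrameBytes(std::size_t width, std::size_t height) {
    const std::size_t luma = width * height;
    const std::size_t chroma = ((width + 1) / 2) * ((height + 1) / 2);
    return luma + 2 * chroma;
}

static_assert(I420FrameBytes(1280, 720) == 1382400, "720p is about 1.4 MB");
static_assert(I420FrameBytes(1920, 1080) == 3110400, "1080p is about 3.1 MB");
```

Both sizes exceed the 1 MB default stack reserve of the MSVC linker, so copy frames into heap storage such as `std::vector`, never into local arrays.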

### Thread Safety

SDK callbacks execute on SDK threads, not your main thread:
- Don't perform heavy operations in callbacks
- Don't call `cleanup()` from within callbacks
- Use thread-safe queues for passing data to UI thread
- Use mutexes when accessing shared state
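
A minimal sketch of such a queue, assuming callbacks push small copyable events and the UI loop drains them once per iteration. `EventQueue` is a hypothetical class, not part of the SDK.

```cpp
#include <mutex>
#include <utility>
#include <vector>

// Hypothetical mutex-protected queue: many producers, one draining consumer
template <typename T>
class EventQueue {
public:
    // Call from SDK callbacks: holds the lock only long enough to append
    void Push(T item) {
        std::lock_guard<std::mutex> lock(mutex_);
        items_.push_back(std::move(item));
    }

    // Call from the UI thread: takes all pending items in FIFO order
    std::vector<T> Drain() {
        std::vector<T> pending;
        std::lock_guard<std::mutex> lock(mutex_);
        pending.swap(items_);
        return pending;
    }

private:
    std::mutex mutex_;
    std::vector<T> items_;
};
```

Because `Drain()` swaps the vector out, the UI thread handles events without holding the lock. Queue copied values rather than pointers that may only be valid during the callback.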

### Consult Official Samples First

When SDK behavior is unexpected, **always check the official samples** before troubleshooting:

**Local samples** (paths depend on where you extracted the SDK and samples):
- `C:\tempsdk\Zoom_VideoSDK_Windows_RawDataDemos\VSDK_SkeletonDemo\` (simplest)
- `C:\tempsdk\sdksamples\zoom-video-sdk-windows-2.4.12\Sample-Libs\x64\demo\`

Official samples show correct patterns for:
- Message pump implementation ✓
- Audio connection strategy ✓
- Error handling ✓
- Memory management ✓

## Video Rendering - Two Approaches

The Zoom SDK provides **two different ways** to render video. Choose based on your needs.

### 🎯 Canvas API (Recommended for Most Use Cases)

**Best for**: Standard applications, clean video quality, ease of implementation

The SDK renders video directly to your HWND. **No YUV conversion needed**.

```cpp
// Subscribe to a user's video with Canvas API
IZoomVideoSDKCanvas* canvas = user->GetVideoCanvas();
if (canvas) {
    ZoomVideoSDKErrors ret = canvas->subscribeWithView(
        hwnd,                                    // Your window handle
        ZoomVideoSDKVideoAspect_PanAndScan,     // Fit to window, may crop
        ZoomVideoSDKResolution_Auto              // Let SDK choose best resolution
    );
    
    if (ret == ZoomVideoSDKErrors_Success) {
        // SDK is now rendering directly to your window!
    }
}

// Unsubscribe when done
if (canvas) {
    canvas->unSubscribeWithView(hwnd);
}
```

**Advantages**:
- ✅ **Best quality** - SDK uses optimized, hardware-accelerated rendering
- ✅ **No artifacts** - Professional video quality
- ✅ **Simple code** - 3 lines to subscribe
- ✅ **Better performance** - No CPU-intensive YUV conversion
- ✅ **Automatic scaling** - SDK handles window resizing
- ✅ **Aspect ratio** - Built-in aspect ratio handling

**Example from official .NET sample**:
```cpp
// Self video preview
IZoomVideoSDKCanvas* canvas = myself->GetVideoCanvas();
canvas->subscribeWithView(selfVideoHwnd, aspect, resolution);

// Remote user video
IZoomVideoSDKCanvas* remoteCanvas = remoteUser->GetVideoCanvas();
remoteCanvas->subscribeWithView(remoteVideoHwnd, aspect, resolution);
```

**Video Aspect Options**:
- `ZoomVideoSDKVideoAspect_Original` - Letterbox/pillarbox, no cropping
- `ZoomVideoSDKVideoAspect_FullFilled` - Fill window, may crop edges
- `ZoomVideoSDKVideoAspect_PanAndScan` - Smart crop to fill window
- `ZoomVideoSDKVideoAspect_LetterBox` - Show full video with black bars
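
The difference between letterboxing and filling comes down to which scale factor wins. This sketch shows the usual geometry with a centered image; it is an assumption about the general idea, not the SDK's internal logic. `ViewRect` and `ScaleToView` are hypothetical names.

```cpp
#include <algorithm>
#include <cassert>
#include <cmath>

struct ViewRect { int x, y, width, height; };  // Hypothetical result type

// fill = false: whole frame visible, bars on two sides (letterbox/pillarbox)
// fill = true:  view fully covered, overflow is cropped (negative x or y)
ViewRect ScaleToView(int srcW, int srcH, int viewW, int viewH, bool fill) {
    assert(srcW > 0 && srcH > 0);
    const double sx = static_cast<double>(viewW) / srcW;
    const double sy = static_cast<double>(viewH) / srcH;
    // Parentheses avoid the min/max macros defined by <windows.h>
    const double scale = fill ? (std::max)(sx, sy) : (std::min)(sx, sy);
    const int w = static_cast<int>(std::lround(srcW * scale));
    const int h = static_cast<int>(std::lround(srcH * scale));
    return {(viewW - w) / 2, (viewH - h) / 2, w, h};
}
```

For a 1280x720 frame in an 800x600 window, letterboxing gives an 800x450 image with 75-pixel bars, while filling gives a 1067x600 image cropped at the sides.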

**Resolution Options**:
- `ZoomVideoSDKResolution_90P`
- `ZoomVideoSDKResolution_180P`
- `ZoomVideoSDKResolution_360P` - Good balance
- `ZoomVideoSDKResolution_720P` - HD quality
- `ZoomVideoSDKResolution_1080P`
- `ZoomVideoSDKResolution_Auto` - Let SDK decide (recommended)

### 🔧 Raw Data Pipe (Advanced Use Cases)

**Best for**: Custom video processing, effects, recording, computer vision

You receive raw YUV420 frames and handle rendering yourself.

```cpp
// 1. Create a delegate to receive frames
class VideoRenderer : public IZoomVideoSDKRawDataPipeDelegate {
public:
    void onRawDataFrameReceived(YUVRawDataI420* data) override {
        int width = data->GetStreamWidth();
        int height = data->GetStreamHeight();
        
        char* yBuffer = data->GetYBuffer();
        char* uBuffer = data->GetUBuffer();
        char* vBuffer = data->GetVBuffer();
        
        // Convert YUV420 to RGB and render
        ConvertYUVToRGB(yBuffer, uBuffer, vBuffer, width, height);
        RenderToWindow(rgbBuffer, width, height);
    }
    
    void onRawDataStatusChanged(RawDataStatus status) override {
        // Handle video on/off
    }
};

// 2. Subscribe to raw data
IZoomVideoSDKRawDataPipe* pipe = user->GetVideoPipe();
VideoRenderer* renderer = new VideoRenderer();
pipe->subscribe(ZoomVideoSDKResolution_720P, renderer);
```

**YUV420 to RGB Conversion** (ITU-R BT.601):
```cpp
void ConvertYUV420ToRGB(char* yBuffer, char* uBuffer, char* vBuffer, 
                        int width, int height) {
    for (int y = 0; y < height; y++) {
        for (int x = 0; x < width; x++) {
            int yIndex = y * width + x;
            int uvIndex = (y / 2) * (width / 2) + (x / 2);
            
            int Y = (unsigned char)yBuffer[yIndex];
            int U = (unsigned char)uBuffer[uvIndex];
            int V = (unsigned char)vBuffer[uvIndex];
            
            // YUV to RGB conversion
            int C = Y - 16;
            int D = U - 128;
            int E = V - 128;
            
            int R = (298 * C + 409 * E + 128) >> 8;
            int G = (298 * C - 100 * D - 208 * E + 128) >> 8;
            int B = (298 * C + 516 * D + 128) >> 8;
            
            // Clamp to [0, 255]
            R = (R < 0) ? 0 : (R > 255) ? 255 : R;
            G = (G < 0) ? 0 : (G > 255) ? 255 : G;
            B = (B < 0) ? 0 : (B > 255) ? 255 : B;
            
            // Store RGB (BGR format for Windows)
            rgbBuffer[yIndex * 3 + 0] = (unsigned char)B;
            rgbBuffer[yIndex * 3 + 1] = (unsigned char)G;
            rgbBuffer[yIndex * 3 + 2] = (unsigned char)R;
        }
    }
}
```
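
The constants 298, 409, 100, 208, and 516 can be derived from the BT.601 luma weights (Kr = 0.299, Kb = 0.114). This sketch shows one way to compute them, assuming limited-range input (Y in 16-235, U/V in 16-240) and 8 fractional bits. `YuvCoeffs` and `LimitedRangeCoeffs` are hypothetical names.

```cpp
#include <cmath>

// Hypothetical holder for the fixed-point factors (scaled by 256)
struct YuvCoeffs { int y, rV, gU, gV, bU; };

YuvCoeffs LimitedRangeCoeffs(double kr, double kb) {
    const double kg = 1.0 - kr - kb;
    const double lumaScale = 255.0 / 219.0;    // Expands Y 16-235 to 0-255
    const double chromaScale = 255.0 / 224.0;  // Expands U/V 16-240
    auto fixed = [](double v) { return static_cast<int>(std::lround(v * 256.0)); };

    return {
        fixed(lumaScale),                                // Multiplies C
        fixed(2.0 * (1.0 - kr) * chromaScale),           // E term added to R
        fixed(2.0 * kb * (1.0 - kb) / kg * chromaScale), // D term subtracted from G
        fixed(2.0 * kr * (1.0 - kr) / kg * chromaScale), // E term subtracted from G
        fixed(2.0 * (1.0 - kb) * chromaScale)            // D term added to B
    };
}
```

`LimitedRangeCoeffs(0.299, 0.114)` yields 298, 409, 100, 208, 516. If colors look shifted, the BT.709 weights (0.2126, 0.0722) yield 298, 459, 55, 136, 541 and may be worth testing.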

**Render with GDI**:
```cpp
// hwnd is the target window handle, owned by your application
void RenderToWindow(unsigned char* rgbBuffer, int width, int height) {
    HDC hdc = GetDC(hwnd);
    
    BITMAPINFO bmi = {};
    bmi.bmiHeader.biSize = sizeof(BITMAPINFOHEADER);
    bmi.bmiHeader.biWidth = width;
    bmi.bmiHeader.biHeight = -height;  // Negative for top-down
    bmi.bmiHeader.biPlanes = 1;
    bmi.bmiHeader.biBitCount = 24;     // 24-bit RGB
    bmi.bmiHeader.biCompression = BI_RGB;
    
    RECT rect;
    GetClientRect(hwnd, &rect);
    
    StretchDIBits(hdc,
        0, 0, rect.right, rect.bottom,  // Destination
        0, 0, width, height,              // Source
        rgbBuffer, &bmi,
        DIB_RGB_COLORS, SRCCOPY);
    
    ReleaseDC(hwnd, hdc);
}
```
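
GDI expects each DIB row to be padded to a multiple of 4 bytes, while the conversion code writes tightly packed rows. The two only agree when `width` is a multiple of 4; otherwise the image appears skewed. Here is a minimal sketch of a padding step, using the hypothetical helpers `DibStride24` and `PadRowsForDib`.

```cpp
#include <cstddef>
#include <cstring>
#include <vector>

// Hypothetical helper: bytes per 24-bit DIB row, rounded up to a 4-byte boundary
std::size_t DibStride24(int width) {
    return (static_cast<std::size_t>(width) * 3 + 3) / 4 * 4;
}

// Hypothetical helper: copy packed BGR rows into a DWORD-aligned buffer
std::vector<unsigned char> PadRowsForDib(const unsigned char* packed, int width, int height) {
    const std::size_t srcStride = static_cast<std::size_t>(width) * 3;
    const std::size_t dstStride = DibStride24(width);
    std::vector<unsigned char> padded(dstStride * height, 0);  // Padding bytes stay zero
    for (int row = 0; row < height; ++row) {
        std::memcpy(padded.data() + row * dstStride, packed + row * srcStride, srcStride);
    }
    return padded;
}
```

To avoid the extra copy, you can instead write converted pixels directly at `row * DibStride24(width)`.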

**Disadvantages**:
- ⚠️ **CPU intensive** - YUV conversion can cause frame drops
- ⚠️ **Artifacts** - Manual rendering may show tearing/artifacts
- ⚠️ **Complex** - More code to maintain
- ⚠️ **Performance** - Slower than Canvas API

**Use Raw Data When**:
- Adding video filters/effects
- Recording to custom formats
- Computer vision processing
- Custom compositing
- Streaming to non-standard outputs

### Self Video vs Remote Users

**Self Video** (your own camera):

**Option A: Canvas API**
```cpp
IZoomVideoSDKSession* session = sdk->getSessionInfo();
IZoomVideoSDKUser* myself = session->getMyself();
IZoomVideoSDKCanvas* canvas = myself->GetVideoCanvas();
canvas->subscribeWithView(selfVideoHwnd, aspect, resolution);
```

**Option B: Video Preview** (for self only)
```cpp
IZoomVideoSDKVideoHelper* videoHelper = sdk->getVideoHelper();
videoHelper->startVideo();  // Start transmission

// For preview rendering
videoHelper->startVideoCanvasPreview(selfVideoHwnd, aspect, resolution);
```

**Remote Users** (other participants):

**Canvas API** (recommended):
```cpp
// In onUserJoin callback
void onUserJoin(IZoomVideoSDKUserHelper*, IVideoSDKVector<IZoomVideoSDKUser*>* userList) {
    for (int i = 0; i < userList->GetCount(); i++) {
        IZoomVideoSDKUser* user = userList->GetItem(i);
        IZoomVideoSDKCanvas* canvas = user->GetVideoCanvas();
        canvas->subscribeWithView(userVideoHwnd, aspect, resolution);
    }
}
```

### Event-Driven Subscription Pattern

⚠️ **CRITICAL**: Video subscription is **manual** and must be **event-driven**. The SDK does not subscribe to users for you.

**Key Events**:

1. **`onSessionJoin`** - Subscribe to self video
2. **`onUserJoin`** - Try to subscribe to new remote users (can fail with error 2 if their video is not ready yet)
3. **`onUserVideoStatusChanged`** - Subscribe once video is ready, and re-subscribe when it turns on/off
4. **`onUserLeave`** - Unsubscribe and clean up

**Complete Pattern**:

```cpp
class MainFrame : public IZoomVideoSDKDelegate {
private:
    std::map<IZoomVideoSDKUser*, IZoomVideoSDKCanvas*> subscribedUsers_;
    HWND videoWindow_;
    
public:
    void onSessionJoin() override {
        // Start your own video
        IZoomVideoSDKVideoHelper* videoHelper = sdk->getVideoHelper();
        videoHelper->startVideo();
        
        // Subscribe to self video
        IZoomVideoSDKUser* myself = sdk->getSessionInfo()->getMyself();
        SubscribeToUser(myself);
    }
    
    void onUserJoin(IZoomVideoSDKUserHelper*, 
                    IVideoSDKVector<IZoomVideoSDKUser*>* userList) override {
        // Get current user to exclude self
        IZoomVideoSDKUser* myself = sdk->getSessionInfo()->getMyself();
        
        for (int i = 0; i < userList->GetCount(); i++) {
            IZoomVideoSDKUser* user = userList->GetItem(i);
            
            // IMPORTANT: Only subscribe to REMOTE users!
            if (user != myself) {
                SubscribeToUser(user);
            }
        }
    }
    
    void onUserVideoStatusChanged(IZoomVideoSDKVideoHelper*, 
                                  IVideoSDKVector<IZoomVideoSDKUser*>* userList) override {
        IZoomVideoSDKUser* myself = sdk->getSessionInfo()->getMyself();
        
        for (int i = 0; i < userList->GetCount(); i++) {
            IZoomVideoSDKUser* user = userList->GetItem(i);
            if (user != myself) {
                // Re-subscribe when video status changes
                SubscribeToUser(user);
            }
        }
    }
    
    void onUserLeave(IZoomVideoSDKUserHelper*, 
                    IVideoSDKVector<IZoomVideoSDKUser*>* userList) override {
        for (int i = 0; i < userList->GetCount(); i++) {
            IZoomVideoSDKUser* user = userList->GetItem(i);
            UnsubscribeFromUser(user);
        }
    }
    
    void onSessionLeave() override {
        // Cleanup all subscriptions
        for (auto& pair : subscribedUsers_) {
            IZoomVideoSDKCanvas* canvas = pair.second;
            if (canvas) {
                canvas->unSubscribeWithView(videoWindow_);
            }
        }
        subscribedUsers_.clear();
    }
    
private:
    void SubscribeToUser(IZoomVideoSDKUser* user) {
        if (!user || subscribedUsers_.find(user) != subscribedUsers_.end())
            return;
            
        IZoomVideoSDKCanvas* canvas = user->GetVideoCanvas();
        if (canvas) {
            ZoomVideoSDKErrors ret = canvas->subscribeWithView(
                videoWindow_,
                ZoomVideoSDKVideoAspect_PanAndScan,
                ZoomVideoSDKResolution_Auto
            );
            
            if (ret == ZoomVideoSDKErrors_Success) {
                subscribedUsers_[user] = canvas;
            }
        }
    }
    
    void UnsubscribeFromUser(IZoomVideoSDKUser* user) {
        auto it = subscribedUsers_.find(user);
        if (it != subscribedUsers_.end()) {
            IZoomVideoSDKCanvas* canvas = it->second;
            if (canvas) {
                canvas->unSubscribeWithView(videoWindow_);
            }
            subscribedUsers_.erase(it);
        }
    }
};
```

**Key Points**:
- ✅ Subscribe in response to events (`onUserJoin`, `onUserVideoStatusChanged`)
- ✅ Always exclude the current user from remote subscriptions
- ✅ Unsubscribe in `onUserLeave`
- ✅ Clean up all subscriptions in `onSessionLeave`
- ✅ Track subscriptions in a map for lifecycle management

### ⚠️ Screen Share Subscription (DIFFERENT from Video!)

**CRITICAL**: Screen share subscription uses `IZoomVideoSDKShareAction` from the callback, NOT `user->GetShareCanvas()`!

```cpp
// WRONG - This won't work for remote screen shares!
user->GetShareCanvas()->subscribeWithView(hwnd, ...);

// CORRECT - Use IZoomVideoSDKShareAction from onUserShareStatusChanged callback
void onUserShareStatusChanged(IZoomVideoSDKShareHelper* pShareHelper,
                               IZoomVideoSDKUser* pUser,
                               IZoomVideoSDKShareAction* pShareAction) {
    if (!pShareAction) return;
    
    ZoomVideoSDKShareStatus status = pShareAction->getShareStatus();
    
    if (status == ZoomVideoSDKShareStatus_Start || 
        status == ZoomVideoSDKShareStatus_Resume) {
        // Subscribe to the share using Canvas API
        IZoomVideoSDKCanvas* shareCanvas = pShareAction->getShareCanvas();
        if (shareCanvas) {
            shareCanvas->subscribeWithView(shareWindow_, 
                ZoomVideoSDKVideoAspect_Original);
        }
    }
    else if (status == ZoomVideoSDKShareStatus_Stop) {
        // Unsubscribe when share stops
        IZoomVideoSDKCanvas* shareCanvas = pShareAction->getShareCanvas();
        if (shareCanvas) {
            shareCanvas->unSubscribeWithView(shareWindow_);
        }
    }
}
```

**Why is share different from video?**
- **Video**: Each user has one video stream → use `user->GetVideoCanvas()`
- **Share**: A user can have multiple share actions (multi-share) → use `IZoomVideoSDKShareAction*` from callback
- The `IZoomVideoSDKShareAction` object represents a specific share stream and contains the share status, type, and rendering interfaces
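
Since one user can have several shares, it makes sense to key share views by share action rather than by user. This sketch uses hypothetical stand-ins (`ShareStatus`, `ShareAction`, `ShareViewTracker`) and assumes the same action pointer is passed for start and stop; verify that against your SDK version.

```cpp
#include <cstddef>
#include <map>

// Hypothetical stand-ins for ZoomVideoSDKShareStatus and IZoomVideoSDKShareAction
enum class ShareStatus { Start, Resume, Stop };
struct ShareAction { int userId; ShareStatus status; };

class ShareViewTracker {
public:
    void OnShareStatusChanged(const ShareAction* action) {
        if (!action) return;
        switch (action->status) {
        case ShareStatus::Start:
        case ShareStatus::Resume:
            // Allocate a view only once per action (subscribe here in a real app)
            if (viewByAction_.count(action) == 0) {
                viewByAction_[action] = nextViewId_++;
            }
            break;
        case ShareStatus::Stop:
            // Release only this action's view (unsubscribe here in a real app)
            viewByAction_.erase(action);
            break;
        }
    }

    std::size_t ActiveViews() const { return viewByAction_.size(); }

private:
    // Assumption: the action pointer stays stable for the life of the share
    std::map<const ShareAction*, int> viewByAction_;
    int nextViewId_ = 0;  // Stands in for a per-share HWND
};
```

Keyed this way, stopping one share leaves the same user's other shares on screen.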

**See also**: [Screen Share Subscription Example](examples/screen-share-subscription.md)

### Multi-User Video Layout

For multiple participants, you need **one HWND per user**:

```cpp
// Create separate windows/panels for each user
HWND selfVideoWindow = CreateWindow(...);   // Your video
HWND user1Window = CreateWindow(...);       // User 1's video
HWND user2Window = CreateWindow(...);       // User 2's video

// Subscribe each user to their own window
myself->GetVideoCanvas()->subscribeWithView(selfVideoWindow, ...);
user1->GetVideoCanvas()->subscribeWithView(user1Window, ...);
user2->GetVideoCanvas()->subscribeWithView(user2Window, ...);
```

**Layout Strategies**:
- Grid layout (2x2, 3x3)
- Gallery view (scrollable)
- Active speaker (large) + thumbnails
- Picture-in-picture
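
As one possible take on the grid strategy, this sketch picks the smallest column count whose square holds every participant and returns one tile per window. `Tile` and `GridLayout` are hypothetical names, and equal-sized tiles with no gaps are an assumption.

```cpp
#include <vector>

struct Tile { int x, y, width, height; };  // Hypothetical: position of one video HWND

// Hypothetical helper: row-major grid of equal tiles inside the parent client area
std::vector<Tile> GridLayout(int userCount, int areaWidth, int areaHeight) {
    std::vector<Tile> tiles;
    if (userCount <= 0) return tiles;

    int cols = 1;
    while (cols * cols < userCount) ++cols;          // ceil(sqrt(userCount))
    const int rows = (userCount + cols - 1) / cols;  // Only as many rows as needed

    const int tileWidth = areaWidth / cols;
    const int tileHeight = areaHeight / rows;
    for (int i = 0; i < userCount; ++i) {
        tiles.push_back({(i % cols) * tileWidth, (i / cols) * tileHeight,
                         tileWidth, tileHeight});
    }
    return tiles;
}
```

Recompute the grid when users join or leave and on `WM_SIZE`, then apply each tile with `MoveWindow`.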

### Common Video Issues

| Issue | Cause | Solution |
|-------|-------|----------|
| Video not showing | Not calling `startVideo()` | Call `videoHelper->startVideo()` in `onSessionJoin` |
| Artifacts/tearing | Using Raw Data Pipe | Switch to Canvas API |
| Poor performance | YUV conversion on UI thread | Use Canvas API or move conversion to worker thread |
| Video freezes | Not processing Windows messages | Add message pump to main loop |
| Can't see self | Subscribing to wrong user | Use `session->getMyself()` for self video |
| Seeing self in remote list | Not excluding self | Check `if (user != myself)` before subscribing |
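
When moving YUV conversion to a worker thread, an unbounded queue can build up latency if conversion falls behind. One option is a single-slot handoff where the newest frame replaces any unprocessed one. This is a sketch under that assumption; `Frame` and `LatestFrameSlot` are hypothetical types.

```cpp
#include <mutex>
#include <utility>
#include <vector>

// Hypothetical frame copy: owns its bytes so it outlives the SDK callback
struct Frame {
    int width = 0;
    int height = 0;
    std::vector<unsigned char> i420;
};

class LatestFrameSlot {
public:
    // Call from the raw data callback with a copied frame
    void Put(Frame frame) {
        std::lock_guard<std::mutex> lock(mutex_);
        if (hasFrame_) ++dropped_;  // The worker had not taken the previous frame
        frame_ = std::move(frame);
        hasFrame_ = true;
    }

    // Call from the worker thread; returns false when nothing new has arrived
    bool TryTake(Frame& out) {
        std::lock_guard<std::mutex> lock(mutex_);
        if (!hasFrame_) return false;
        out = std::move(frame_);
        hasFrame_ = false;
        return true;
    }

    int Dropped() const {
        std::lock_guard<std::mutex> lock(mutex_);
        return dropped_;
    }

private:
    mutable std::mutex mutex_;
    Frame frame_;
    bool hasFrame_ = false;
    int dropped_ = 0;
};
```

Dropping frames suits live display; for recording, where every frame matters, a bounded queue is usually the better fit.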

## Complete Documentation Library

This skill includes comprehensive guides organized by category:

### Core Concepts (Start Here!)
- **[SDK Architecture Pattern](concepts/sdk-architecture-pattern.md)** - Universal 3-step pattern for ANY feature
- **[Singleton Hierarchy](concepts/singleton-hierarchy.md)** - 5-level navigation guide
- **[Canvas vs Raw Data](concepts/canvas-vs-raw-data.md)** - Choose your rendering approach

### Complete Examples
- **[Session Join Pattern](examples/session-join-pattern.md)** - JWT auth + session join with full code
- **[Video Rendering](examples/video-rendering.md)** - Canvas API video display
- **[Screen Share Subscription](examples/screen-share-subscription.md)** - View remote screen shares (DIFFERENT from video!)
- **[Raw Video Capture](examples/raw-video-capture.md)** - YUV420 frame capture
- **[Raw Audio Capture](examples/raw-audio-capture.md)** - PCM audio capture
- **[Send Raw Video](examples/send-raw-video.md)** - Virtual camera (inject custom video)
- **[Send Raw Audio](examples/send-raw-audio.md)** - Virtual mic (inject custom audio)
- **[Cloud Recording](examples/cloud-recording.md)** - Cloud recording control
- **[Command Channel](examples/command-channel.md)** - Custom command messaging
- **[Transcription](examples/transcription.md)** - Live transcription/captions

### UI Framework Integration
- **[Win32 Native](examples/dotnet-winforms/README.md#option-1-win32-native-c---direct-sdk)** - Direct SDK usage with Canvas API (best performance)
- **[WinForms (.NET)](examples/dotnet-winforms/README.md#option-2-winforms-c--ccli-wrapper)** - C++/CLI wrapper + Raw Data Pipe
- **[WPF (.NET)](examples/dotnet-winforms/README.md#option-3-wpf-c--ccli-wrapper)** - C++/CLI wrapper + BitmapSource conversion
- **[Production Quality Guidelines](examples/dotnet-winforms/README.md#production-quality-review)** - Checklist and common issues

### C++/CLI Wrapper Patterns (Wrapping ANY Native Library)
- **[Complete Guide](examples/dotnet-winforms/README.md#ccli-wrapper-patterns-for-net-integration)** - 8 patterns for native→.NET interop
- **[Pattern 1: Basic Structure](examples/dotnet-winforms/README.md#pattern-1-basic-wrapper-structure)** - Project setup, class layout
- **[Pattern 2: void* Pointers](examples/dotnet-winforms/README.md#pattern-2-opaque-void-pointers)** - Hide native types
- **[Pattern 3: gcroot Callbacks](examples/dotnet-winforms/README.md#pattern-3-gcrootT-for-nativemanaged-callbacks)** - Native→Managed events
- **[Pattern 4: IDisposable](examples/dotnet-winforms/README.md#pattern-4-destructor--finalizer-idisposable)** - Cleanup pattern
- **[Pattern 5: Strings](examples/dotnet-winforms/README.md#pattern-5-string-conversion)** - String^ ↔ wstring/string
- **[Pattern 6: Arrays](examples/dotnet-winforms/README.md#pattern-6-arraybuffer-conversion)** - pin_ptr, Marshal::Copy
- **[Pattern 7: Threading](examples/dotnet-winforms/README.md#pattern-7-thread-marshaling-native-thread--ui-thread)** - UI thread dispatch
- **[Pattern 8: LockBits](examples/dotnet-winforms/README.md#pattern-8-lockbits-for-fast-image-manipulation)** - Fast image conversion
- **[Common Errors](examples/dotnet-winforms/README.md#common-wrapper-errors)** - Troubleshooting

### Troubleshooting
- **[Windows Message Loop](troubleshooting/windows-message-loop.md)** - **CRITICAL**: Why callbacks don't fire
- **[Build Errors](troubleshooting/build-errors.md)** - SDK header dependency fixes
- **[Common Issues](troubleshooting/common-issues.md)** - Quick diagnostics & error codes

### References
- **[API Reference](references/windows-reference.md)** - 5-level API hierarchy, methods, error codes
- **[Delegate Methods](references/delegate-methods.md)** - All 80+ callback methods
- **[SKILL.md](SKILL.md)** - Complete navigation guide

### Most Critical Issues (From Real Debugging)

1. **Callbacks not firing** → Missing Windows message loop (99% of issues)
   - See: [Windows Message Loop Guide](troubleshooting/windows-message-loop.md)

2. **Video subscribe returns error 2** → Subscribing too early
   - See: [Video Rendering](examples/video-rendering.md) - Subscribe in `onUserVideoStatusChanged`

3. **Abstract class errors** → Missing virtual method implementations
   - See: [Delegate Methods](references/delegate-methods.md)

### Key Insight

**Once you learn the 3-step pattern, you can implement ANY feature:**
1. Get singleton
2. Implement delegate
3. Subscribe & use

See: [SDK Architecture Pattern](concepts/sdk-architecture-pattern.md)
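
The shape of the pattern can be sketched without the SDK. Every type here (`FakeSdk`, `FakeMessageHelper`, `IMessageListener`, `Inbox`) is a hypothetical stand-in, and the fake helper echoes messages synchronously, unlike real SDK callbacks.

```cpp
#include <string>
#include <vector>

// Hypothetical delegate interface
class IMessageListener {
public:
    virtual ~IMessageListener() = default;
    virtual void onMessage(const std::string& text) = 0;
};

// Hypothetical feature helper that echoes messages to its listener
class FakeMessageHelper {
public:
    void SetListener(IMessageListener* listener) { listener_ = listener; }
    void Send(const std::string& text) {
        if (listener_) listener_->onMessage(text);
    }
private:
    IMessageListener* listener_ = nullptr;
};

// Hypothetical SDK root object that owns the helper
class FakeSdk {
public:
    static FakeSdk& Instance() {
        static FakeSdk sdk;
        return sdk;
    }
    FakeMessageHelper* GetMessageHelper() { return &helper_; }
private:
    FakeMessageHelper helper_;
};

// Step 2: implement the delegate
class Inbox : public IMessageListener {
public:
    void onMessage(const std::string& text) override { messages.push_back(text); }
    std::vector<std::string> messages;
};

std::vector<std::string> RunPattern() {
    FakeMessageHelper* helper = FakeSdk::Instance().GetMessageHelper();  // Step 1
    Inbox inbox;
    helper->SetListener(&inbox);   // Step 3: subscribe...
    helper->Send("hello");         // ...and use
    helper->SetListener(nullptr);  // Unsubscribe before the delegate is destroyed
    return inbox.messages;
}
```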

## Resources

- **Official Docs**: https://developers.zoom.us/docs/video-sdk/windows/
- **API Reference**: https://marketplacefront.zoom.us/sdk/custom/windows/
- **Dev Forum**: https://devforum.zoom.us/
- **GitHub Samples**: https://github.com/zoom/videosdk-windows-rawdata-sample
- **Working Sample**: `C:\tempsdk\zoom-video-sdk-windows-sample\` (complete implementation)

---

**Need help?** Start with [SKILL.md](SKILL.md) for complete navigation.


# Zoom Video SDK Windows - Complete Documentation Index

## Quick Start Path

**If you're new to the SDK, follow this order:**

0. **Overview** → [windows.md](windows.md)
1. **Read the architecture pattern** → [concepts/sdk-architecture-pattern.md](concepts/sdk-architecture-pattern.md)
   - Universal formula: Singleton → Delegate → Subscribe
   - Once you understand this, you can implement any feature

2. **Fix build errors** → [troubleshooting/build-errors.md](troubleshooting/build-errors.md)
   - SDK header dependencies
   - Required include order

3. **Implement session join** → [examples/session-join-pattern.md](examples/session-join-pattern.md)
   - Complete working JWT + session join code

4. **Fix callback issues** → [troubleshooting/windows-message-loop.md](troubleshooting/windows-message-loop.md)
   - **CRITICAL**: Why callbacks don't fire without Windows message loop

5. **Implement video** → [examples/video-rendering.md](examples/video-rendering.md)
   - Canvas API (SDK-rendered) vs Raw Data Pipe

6. **Troubleshoot any issues** → [troubleshooting/common-issues.md](troubleshooting/common-issues.md)
   - Quick diagnostic checklist
   - Error code tables

---

## Documentation Structure

```
video-sdk/windows/
├── SKILL.md                           # This file - skill overview and navigation guide
├── windows.md                          # Secondary overview doc (pointer-style)
│
├── concepts/                          # Core architectural patterns
│   ├── sdk-architecture-pattern.md   # Universal formula for ANY feature
│   ├── singleton-hierarchy.md        # 5-level navigation guide
│   └── canvas-vs-raw-data.md         # SDK-rendered vs self-rendered choice
│
├── examples/                          # Complete working code
│   ├── session-join-pattern.md       # JWT auth + session join
│   ├── video-rendering.md            # Canvas API video display
│   ├── screen-share-subscription.md  # View remote screen shares
│   ├── raw-video-capture.md          # YUV420 raw frame capture
│   ├── raw-audio-capture.md          # PCM audio capture
│   ├── send-raw-video.md             # Virtual camera (inject video)
│   ├── send-raw-audio.md             # Virtual mic (inject audio)
│   ├── cloud-recording.md            # Cloud recording control
│   ├── command-channel.md            # Custom command messaging
│   ├── transcription.md              # Live transcription/captions
│   └── dotnet-winforms/              # UI Framework integration
│       └── README.md                 # Win32, WinForms, WPF patterns
│                                     # C++/CLI wrapper patterns
│                                     # Production quality guidelines
│
├── troubleshooting/                   # Problem solving guides
│   ├── windows-message-loop.md       # CRITICAL - Why callbacks fail
│   ├── build-errors.md               # Header dependency fixes
│   └── common-issues.md              # Quick diagnostic workflow
│
└── references/                        # Reference documentation
    ├── windows-reference.md           # API hierarchy, methods, error codes
    ├── delegate-methods.md            # All 80+ callback methods
    └── samples.md                     # Official samples guide
```

---

## By Use Case

### I want to build a video app
1. [SDK Architecture Pattern](concepts/sdk-architecture-pattern.md) - Understand the pattern
2. [Session Join Pattern](examples/session-join-pattern.md) - Join sessions
3. [Video Rendering](examples/video-rendering.md) - Display video
4. [Windows Message Loop](troubleshooting/windows-message-loop.md) - Fix callback issues

### I'm getting build errors
1. [Build Errors Guide](troubleshooting/build-errors.md) - SDK header dependencies
2. [Delegate Methods](references/delegate-methods.md) - Abstract class errors
3. [Common Issues](troubleshooting/common-issues.md) - Linker errors

### I'm getting runtime errors
1. [Windows Message Loop](troubleshooting/windows-message-loop.md) - Callbacks not firing
2. [Common Issues](troubleshooting/common-issues.md) - Error code tables

### I want to view screen shares
1. [Screen Share Subscription](examples/screen-share-subscription.md) - **DIFFERENT from video!**
2. [SDK Architecture Pattern](concepts/sdk-architecture-pattern.md) - Event-driven pattern
3. [Video Rendering](examples/video-rendering.md) - Compare with video subscription

### I want to capture raw video/audio
1. [Canvas vs Raw Data](concepts/canvas-vs-raw-data.md) - Choose your approach
2. [Raw Video Capture](examples/raw-video-capture.md) - YUV420 frame capture
3. [Raw Audio Capture](examples/raw-audio-capture.md) - PCM audio capture
4. [SDK Architecture Pattern](concepts/sdk-architecture-pattern.md) - Subscription pattern

### I want to send custom video/audio (virtual camera/mic)
1. [Send Raw Video](examples/send-raw-video.md) - Inject custom video frames
2. [Send Raw Audio](examples/send-raw-audio.md) - Inject custom audio
3. [SDK Architecture Pattern](concepts/sdk-architecture-pattern.md) - External source pattern

### I want to record sessions
1. [Cloud Recording](examples/cloud-recording.md) - Start/stop cloud recording
2. [API Reference](references/windows-reference.md) - Recording helper methods

### I want to use live transcription
1. [Transcription](examples/transcription.md) - Enable live captions
2. [Delegate Methods](references/delegate-methods.md) - Transcription callbacks

### I want custom messaging between participants
1. [Command Channel](examples/command-channel.md) - Send custom commands
2. [API Reference](references/windows-reference.md) - Command channel methods

### I want to build a Win32 native app
1. [Win32 Integration](examples/dotnet-winforms/README.md#option-1-win32-native-c---direct-sdk) - Direct SDK + Canvas API
2. [Video Rendering](examples/video-rendering.md) - Canvas API patterns
3. [Production Guidelines](examples/dotnet-winforms/README.md#production-quality-review) - Best practices

### I want to build a WinForms (.NET) app
1. [WinForms Integration](examples/dotnet-winforms/README.md#option-2-winforms-c--ccli-wrapper) - C++/CLI wrapper + Raw Data
2. [C++/CLI Patterns](examples/dotnet-winforms/README.md#ccli-wrapper-patterns-for-net-integration) - gcroot, Finalizer, LockBits
3. [Production Guidelines](examples/dotnet-winforms/README.md#production-quality-review) - IDisposable, thread safety

### I want to build a WPF (.NET) app
1. [WPF Integration](examples/dotnet-winforms/README.md#option-3-wpf-c--ccli-wrapper) - C++/CLI + BitmapSource
2. [Bitmap Conversion](examples/dotnet-winforms/README.md#2-bitmap--bitmapsource-conversion) - Freeze(), Dispatcher
3. [Production Guidelines](examples/dotnet-winforms/README.md#production-quality-review) - Performance optimization

### I want to use C# / .NET Framework (general)
1. [.NET Integration Overview](examples/dotnet-winforms/README.md) - **Complete C++/CLI wrapper guide**
2. [Raw Video Capture](examples/raw-video-capture.md) - YUV→RGB conversion patterns
3. [Session Join Pattern](examples/session-join-pattern.md) - SDK initialization flow
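
The YUV→RGB step in this list is plain arithmetic over the three YUV420 planes. Here is a minimal sketch, assuming tightly packed planar (I420) buffers and BT.601 limited-range color; the name `I420ToBgra` is hypothetical, and you should check the frame's actual stride and color range against the SDK headers.

```cpp
#include <cassert>
#include <cstddef>
#include <cstdint>
#include <vector>

// Scales a fixed-point (x256) channel value down and clamps it to 0..255.
static std::uint8_t ToByte(int fixedPoint) {
    if (fixedPoint < 0) return 0;
    const int value = fixedPoint >> 8;
    return static_cast<std::uint8_t>(value > 255 ? 255 : value);
}

// Hypothetical helper. Assumes tightly packed I420 planes (no row padding)
// and BT.601 limited-range input. Output is 4 bytes per pixel: B, G, R, A.
std::vector<std::uint8_t> I420ToBgra(const std::uint8_t* yPlane,
                                     const std::uint8_t* uPlane,
                                     const std::uint8_t* vPlane,
                                     int width, int height) {
    assert(width > 0 && height > 0);
    // U and V are subsampled 2x in both directions.
    const int chromaWidth = (width + 1) / 2;
    std::vector<std::uint8_t> out(static_cast<std::size_t>(width) * height * 4);

    std::size_t o = 0;
    for (int row = 0; row < height; ++row) {
        for (int col = 0; col < width; ++col) {
            const int chromaIndex = (row / 2) * chromaWidth + (col / 2);
            const int c = yPlane[row * width + col] - 16;
            const int d = uPlane[chromaIndex] - 128;
            const int e = vPlane[chromaIndex] - 128;

            out[o++] = ToByte(298 * c + 516 * d + 128);            // Blue
            out[o++] = ToByte(298 * c - 100 * d - 208 * e + 128);  // Green
            out[o++] = ToByte(298 * c + 409 * e + 128);            // Red
            out[o++] = 255;                                        // Opaque alpha
        }
    }
    return out;
}
```

BGRA is used because it matches the in-memory byte order of a 32-bit GDI+ bitmap, so each row can be copied into the buffer returned by `LockBits`.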

### I want to wrap ANY native C++ library for .NET
1. [C++/CLI Wrapper Patterns](examples/dotnet-winforms/README.md#ccli-wrapper-patterns-for-net-integration) - **Complete 8-pattern guide**
2. [Pattern 1: Basic Structure](examples/dotnet-winforms/README.md#pattern-1-basic-wrapper-structure) - Project setup + class layout
3. [Pattern 3: gcroot Callbacks](examples/dotnet-winforms/README.md#pattern-3-gcrootT-for-nativemanaged-callbacks) - Native→Managed events
4. [Pattern 4: IDisposable](examples/dotnet-winforms/README.md#pattern-4-destructor--finalizer-idisposable) - Cleanup pattern
5. [Common Errors](examples/dotnet-winforms/README.md#common-wrapper-errors) - Troubleshooting
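
The class-layout and cleanup patterns in this list come down to two ideas: hold the native object behind an opaque pointer, and make cleanup safe to run more than once. Here is a minimal sketch in standard C++ rather than C++/CLI, so it compiles anywhere; every name (`NativeSession`, `SessionWrapper`, `Release`, `LiveSessions`) is hypothetical and is not taken from the linked guide.

```cpp
#include <cassert>

// Hypothetical native side: would normally live in a .cpp file,
// so the wrapper's header never needs to see the NativeSession type.
static int g_liveSessions = 0;
struct NativeSession {
    NativeSession() { ++g_liveSessions; }
    ~NativeSession() { --g_liveSessions; }
};
void* CreateNativeSession() { return new NativeSession(); }
void DestroyNativeSession(void* handle) {
    assert(handle != nullptr);
    delete static_cast<NativeSession*>(handle);
}
int LiveSessions() { return g_liveSessions; }

// Hypothetical wrapper: stores only an opaque void* handle.
class SessionWrapper {
public:
    SessionWrapper() : handle_(CreateNativeSession()) {}
    SessionWrapper(const SessionWrapper&) = delete;
    SessionWrapper& operator=(const SessionWrapper&) = delete;

    // Mirrors the C++/CLI destructor ~Class(), which delegates to !Class().
    ~SessionWrapper() { Release(); }

    // Mirrors the C++/CLI finalizer !Class(): frees native memory exactly once.
    void Release() {
        if (handle_ != nullptr) {
            DestroyNativeSession(handle_);
            handle_ = nullptr;
        }
    }

private:
    void* handle_;
};
```

Nulling the handle after the first release is what makes a repeated cleanup call harmless instead of a double free.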

### I want to implement a specific feature
1. [SDK Architecture Pattern](concepts/sdk-architecture-pattern.md) - **START HERE!**
2. [Singleton Hierarchy](concepts/singleton-hierarchy.md) - Navigate to the feature
3. [API Reference](references/windows-reference.md) - Method signatures

---

## Most Critical Documents

### 1. SDK Architecture Pattern (MASTER DOCUMENT)
**[concepts/sdk-architecture-pattern.md](concepts/sdk-architecture-pattern.md)**

The universal 3-step pattern:
1. Get the singleton (SDK, helpers, session, users)
2. Implement the delegate (event callbacks)
3. Subscribe to events and use the feature
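
The three steps can be sketched with mock types. This is a minimal sketch of the shape of the pattern, not the SDK's API: `MockSdk`, `ISessionDelegate`, `AppDelegate`, and their methods are hypothetical stand-ins (only the names `onSessionJoin` and `addListener` come from this guide).

```cpp
#include <algorithm>
#include <cassert>
#include <vector>

// Hypothetical stand-in for the SDK's delegate interface.
struct ISessionDelegate {
    virtual ~ISessionDelegate() = default;
    virtual void onSessionJoin() = 0;
};

// Hypothetical stand-in for the SDK singleton.
class MockSdk {
public:
    static MockSdk& instance() {
        static MockSdk sdk;
        return sdk;
    }
    void addListener(ISessionDelegate* listener) {
        assert(listener != nullptr);
        listeners_.push_back(listener);
    }
    void removeListener(ISessionDelegate* listener) {
        listeners_.erase(
            std::remove(listeners_.begin(), listeners_.end(), listener),
            listeners_.end());
    }
    // The mock notifies listeners immediately; the real SDK delivers
    // callbacks later, through the Windows message loop.
    void join() {
        for (ISessionDelegate* listener : listeners_) listener->onSessionJoin();
    }

private:
    MockSdk() = default;
    std::vector<ISessionDelegate*> listeners_;
};

// Step 2: implement the delegate.
struct AppDelegate : ISessionDelegate {
    bool joined = false;
    void onSessionJoin() override { joined = true; }
};

bool RunPattern() {
    MockSdk& sdk = MockSdk::instance();  // Step 1: get the singleton.
    AppDelegate listener;
    sdk.addListener(&listener);          // Step 3: subscribe, then use.
    sdk.join();
    sdk.removeListener(&listener);       // Unregister before it goes out of scope.
    return listener.joined;
}
```

The listener is registered before `join()` is called so that the join event cannot be missed.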

### 2. Windows Message Loop (MOST COMMON ISSUE)
**[troubleshooting/windows-message-loop.md](troubleshooting/windows-message-loop.md)**

99% of "callbacks not firing" issues are caused by missing Windows message loop.
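
A console app has no message loop by default, so it has to pump messages itself while waiting for a callback. Here is a minimal sketch, assuming the pump runs on the thread that initialized the SDK; `PeekMessage`, `TranslateMessage`, and `DispatchMessage` are standard Win32 calls, while `DrainWin32Messages`, `PumpUntil`, and the 10 ms poll interval are hypothetical choices.

```cpp
#include <atomic>
#include <cassert>
#include <chrono>
#include <functional>
#include <thread>

#ifdef _WIN32
#include <windows.h>

// Hypothetical helper: dispatches every message queued for this thread.
// Returns false if WM_QUIT was received.
bool DrainWin32Messages() {
    MSG msg;
    while (PeekMessage(&msg, nullptr, 0, 0, PM_REMOVE)) {
        if (msg.message == WM_QUIT) return false;
        TranslateMessage(&msg);
        DispatchMessage(&msg);
    }
    return true;
}
#endif

// Hypothetical helper: keeps draining messages until a callback sets `done`.
// Returns false on timeout or when `drain` reports a quit request.
bool PumpUntil(const std::atomic<bool>& done,
               std::chrono::milliseconds timeout,
               const std::function<bool()>& drain) {
    assert(drain != nullptr);
    const auto deadline = std::chrono::steady_clock::now() + timeout;
    while (!done.load()) {
        if (std::chrono::steady_clock::now() >= deadline) return false;
        if (!drain()) return false;
        // Assumed interval: a short sleep avoids spinning a full CPU core.
        std::this_thread::sleep_for(std::chrono::milliseconds(10));
    }
    return true;
}
```

For example, set a `joined` flag in `onSessionJoin` and wait with `PumpUntil(joined, std::chrono::seconds(30), DrainWin32Messages)`. Blocking on a bare `Sleep` instead leaves the queued callbacks undelivered.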

### 3. Singleton Hierarchy (NAVIGATION MAP)
**[concepts/singleton-hierarchy.md](concepts/singleton-hierarchy.md)**

A 5-level navigation map showing how to reach every feature.

---

## Key Learnings

### Critical Discoveries

1. **Windows Message Loop is MANDATORY**
   - The SDK delivers callbacks through the Windows message pump
   - Without a running loop, callbacks are queued but never fire
   - See: [Windows Message Loop Guide](troubleshooting/windows-message-loop.md)

2. **Subscribe in `onUserVideoStatusChanged`, NOT `onUserJoin`**
   - A user's video may not be ready at the moment they join
   - Wait for the video status change callback before subscribing
   - See: [Video Rendering](examples/video-rendering.md)

3. **Two Rendering Paths**
   - Canvas API: the SDK renders to your `HWND` (recommended)
   - Raw Data Pipe: you receive YUV frames and render them yourself (advanced)
   - See: [Canvas vs Raw Data](concepts/canvas-vs-raw-data.md)

4. **Helpers Control YOUR Streams Only**
   - `videoHelper->startVideo()` starts YOUR camera
   - To see other participants, subscribe to each user's Canvas or Raw Data Pipe
   - See: [Singleton Hierarchy](concepts/singleton-hierarchy.md)

5. **Integration Differs by UI Framework**
   - **Win32**: Direct SDK access, Canvas API (SDK renders to your `HWND`) - best performance
   - **WinForms**: C++/CLI wrapper, Raw Data Pipe, YUV→`Bitmap` conversion, `InvokeRequired`
   - **WPF**: Same wrapper plus `Bitmap`→`BitmapSource` conversion, `Dispatcher`, `Freeze()`
   - See: [UI Framework Integration](examples/dotnet-winforms/README.md)

6. **C++/CLI Wrapper Patterns (for ANY native library → .NET)**
   - `void*` pointers - hide native types from managed headers
   - `gcroot<T^>` - keep managed objects alive while native code holds a reference to them
   - Destructor + Finalizer - `~Class()` (maps to `IDisposable`) and `!Class()` (GC fallback) for cleanup
   - `pin_ptr` + `Marshal::Copy` - array/buffer conversion
   - `LockBits` - roughly 100x faster than `SetPixel` for image manipulation
   - Thread marshaling - `InvokeRequired` (WinForms) / `Dispatcher` (WPF)
   - See: [C++/CLI Wrapper Guide](examples/dotnet-winforms/README.md#ccli-wrapper-patterns-for-net-integration)

7. **Audio Connection Timing**
   - Set `audioOption.connect = false` in the join options so audio does not auto-connect
   - Call `startAudio()` in the `onSessionJoin` callback
   - See: [Production Guidelines](examples/dotnet-winforms/README.md#production-quality-review)
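
The audio timing rule in item 7 splits the work into two moments: before the join and after it. Here is a minimal sketch with mock types; `audioOption.connect`, `startAudio()`, and `onSessionJoin` come from this guide, while `MockSessionContext`, `MockAudioHelper`, `MakeJoinContext`, and `AudioJoinHandler` are hypothetical stand-ins with simplified signatures.

```cpp
#include <cassert>
#include <string>

// Hypothetical stand-ins for the SDK's join options and audio helper.
struct MockAudioOption {
    bool connect;
};
struct MockSessionContext {
    std::string sessionName;
    MockAudioOption audioOption;
};
struct MockAudioHelper {
    bool started = false;
    void startAudio() { started = true; }
};

// Before joining: don't connect audio yet.
MockSessionContext MakeJoinContext(const std::string& sessionName) {
    assert(!sessionName.empty());
    MockSessionContext context;
    context.sessionName = sessionName;
    context.audioOption.connect = false;
    return context;
}

// After joining: start audio only once the session is confirmed.
class AudioJoinHandler {
public:
    explicit AudioJoinHandler(MockAudioHelper& audio) : audio_(audio) {}
    void onSessionJoin() {
        if (!audio_.started) audio_.startAudio();
    }

private:
    MockAudioHelper& audio_;
};
```

Deferring `startAudio()` to the callback means it only runs against a session that is known to exist.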

---

## Quick Reference

### "My code won't compile"
→ [Build Errors Guide](troubleshooting/build-errors.md)

### "Callbacks never fire"
→ [Windows Message Loop](troubleshooting/windows-message-loop.md)

### "Video subscription returns error 2"
→ [Video Rendering](examples/video-rendering.md) - Subscribe in `onUserVideoStatusChanged`
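
A minimal sketch of that timing: error 2 here comes from subscribing too early, when the user's video may not be ready yet. The callback names come from this guide; `MockUser`, `VideoSubscriber`, and the single-user callback signatures are hypothetical simplifications of the real delegate methods.

```cpp
#include <cassert>
#include <string>
#include <unordered_set>

// Hypothetical stand-in for a remote user and their video canvas.
struct MockUser {
    std::string id;
    bool videoOn = false;
    // The mock returns 0 for success and error 2 when subscribing too early.
    int subscribe() const { return videoOn ? 0 : 2; }
};

class VideoSubscriber {
public:
    // Intentionally does not subscribe: video may not be ready yet.
    void onUserJoin(const MockUser& user) { assert(!user.id.empty()); }

    void onUserVideoStatusChanged(const MockUser& user) {
        if (!user.videoOn) {
            // Forget the user so a later "video on" event subscribes again.
            subscribed_.erase(user.id);
            return;
        }
        // Skip users that are already subscribed; record only on success.
        if (subscribed_.count(user.id) == 0 && user.subscribe() == 0) {
            subscribed_.insert(user.id);
        }
    }

    bool isSubscribed(const std::string& id) const {
        return subscribed_.count(id) > 0;
    }

private:
    std::unordered_set<std::string> subscribed_;
};
```

Tracking subscribed users keeps repeated status events from triggering duplicate subscriptions. Real code would also call the SDK's unsubscribe method in the "video off" branch.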

### "Abstract class error"
→ [Delegate Methods](references/delegate-methods.md)
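
In C++, this error appears when a class leaves any inherited pure virtual method unimplemented. One way to keep that manageable with 80+ callbacks is a base class of empty stubs. Here is a minimal sketch with a hypothetical three-method interface (`IMockDelegate`, `StubDelegate`, `AppDelegate`, and the signatures are assumptions, not the SDK's declarations).

```cpp
#include <cassert>
#include <string>
#include <type_traits>
#include <vector>

// Hypothetical stand-in for the SDK delegate: every method is pure virtual.
struct IMockDelegate {
    virtual ~IMockDelegate() = default;
    virtual void onSessionJoin() = 0;
    virtual void onUserJoin(const std::string& userId) = 0;
    virtual void onUserVideoStatusChanged(const std::string& userId) = 0;
};

// Overrides only one method, so it is still abstract and cannot be created.
struct IncompleteDelegate : IMockDelegate {
    void onSessionJoin() override {}
};
static_assert(std::is_abstract<IncompleteDelegate>::value,
              "missing overrides leave the class abstract");

// Provides an empty body for every callback, written once.
struct StubDelegate : IMockDelegate {
    void onSessionJoin() override {}
    void onUserJoin(const std::string&) override {}
    void onUserVideoStatusChanged(const std::string&) override {}
};

// Application code overrides only the callbacks it cares about.
struct AppDelegate : StubDelegate {
    std::vector<std::string> users;
    void onUserJoin(const std::string& userId) override {
        assert(!userId.empty());
        users.push_back(userId);
    }
};
```

Marking each method `override` also turns a signature mismatch after an SDK upgrade into a clear compile error at that method.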

### "How do I implement [feature]?"
→ [SDK Architecture Pattern](concepts/sdk-architecture-pattern.md)

### "How do I navigate to [controller]?"
→ [Singleton Hierarchy](concepts/singleton-hierarchy.md)

### "What does this error code mean?"
→ [Common Issues](troubleshooting/common-issues.md)

---

## Document Version

Based on **Zoom Video SDK for Windows v2.x**

---

**Happy coding!**

Remember: The [SDK Architecture Pattern](concepts/sdk-architecture-pattern.md) is your key to unlocking the entire SDK. Read it first!

## Operations

- [RUNBOOK.md](RUNBOOK.md) - 5-minute preflight and debugging checklist.
