# Canvas API vs Raw Data Pipe

## The Two Rendering Paths

The Zoom Video SDK provides **two distinct ways** to render video. Your choice affects quality, performance, and capabilities.

```
┌─────────────────────────────────────────────────────────────────┐
│                     RENDERING DECISION                          │
├─────────────────────────────────────────────────────────────────┤
│  Canvas API (SDK-Rendered)     │  Raw Data Pipe (Self-Rendered) │
│  ──────────────────────────────│─────────────────────────────── │
│  SDK renders to your HWND      │  You receive YUV420 frames     │
│  Best quality, zero effort     │  Full control, more work       │
│  Standard video apps           │  AI, effects, recording        │
└─────────────────────────────────────────────────────────────────┘
```

---

## Quick Decision Guide

| Use Case | Recommended Approach |
|----------|---------------------|
| Standard video conferencing UI | **Canvas API** |
| Video grid/gallery layout | **Canvas API** |
| Simple video display | **Canvas API** |
| Custom video effects/filters | Raw Data Pipe |
| AI/ML video processing | Raw Data Pipe |
| Custom recording format | Raw Data Pipe |
| Video compositing | Raw Data Pipe |

**Default recommendation: Canvas API** unless you need frame-level access.

---

## Canvas API (SDK-Rendered)

### How It Works

```
IZoomVideoSDKUser
    └── GetVideoCanvas()
        └── IZoomVideoSDKCanvas
            └── subscribeWithView(HWND, aspect, resolution)
                └── SDK renders directly to your window
                    └── Hardware-accelerated, optimized
```

### Code Example

```cpp
// Get user's canvas
IZoomVideoSDKCanvas* canvas = user->GetVideoCanvas();

// Subscribe - SDK renders to your window
ZoomVideoSDKErrors err = canvas->subscribeWithView(
    hwnd,                                // Your window handle
    ZoomVideoSDKVideoAspect_PanAndScan,  // Aspect ratio handling
    ZoomVideoSDKResolution_Auto          // Let SDK choose
);

if (err == ZoomVideoSDKErrors_Success) {
    // Done! SDK is now rendering to your window
}

// To stop
canvas->unSubscribeWithView(hwnd);
```
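
Every successful subscribe needs a matching unsubscribe, which is easy to miss on early returns. One way to pair them is a small RAII guard. This is a minimal sketch; `SubscriptionGuard` is a hypothetical helper, not an SDK type.

```cpp
#include <functional>
#include <utility>

// Hypothetical helper (not part of the SDK): runs a cleanup action at most once.
class SubscriptionGuard {
public:
    explicit SubscriptionGuard(std::function<void()> unsubscribe)
        : unsubscribe(std::move(unsubscribe)) {}

    ~SubscriptionGuard() { Release(); }

    // Copying would run the cleanup twice, so it is disabled
    SubscriptionGuard(const SubscriptionGuard&) = delete;
    SubscriptionGuard& operator=(const SubscriptionGuard&) = delete;

    // Unsubscribe early; later calls and the destructor do nothing
    void Release() {
        if (unsubscribe) {
            std::function<void()> action = std::move(unsubscribe);
            unsubscribe = nullptr;
            action();
        }
    }

private:
    std::function<void()> unsubscribe;
};
```

After a successful subscribe, create the guard with `SubscriptionGuard guard([=] { canvas->unSubscribeWithView(hwnd); });`. This assumes `canvas` and `hwnd` are still valid when the guard is destroyed.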

### Aspect Ratio Options

| Option | Behavior |
|--------|----------|
| `ZoomVideoSDKVideoAspect_Original` | Letterbox/pillarbox, no cropping |
| `ZoomVideoSDKVideoAspect_FullFilled` | Fill window, may crop edges |
| `ZoomVideoSDKVideoAspect_PanAndScan` | Smart crop to fill window |
| `ZoomVideoSDKVideoAspect_LetterBox` | Show full video with black bars |
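
The difference between showing bars and cropping comes down to which scale factor is used. The sketch below shows that geometry, assuming a simple centered crop; it is not the SDK's algorithm, and `FitVideo`, `FitMode`, and `DestRect` are hypothetical names.

```cpp
#include <cmath>

// Hypothetical types for illustration only
struct DestRect { int x, y, width, height; };
enum class FitMode { Letterbox, CropToFill };

// Returns where the scaled video lands relative to the window's top-left corner.
// Assumes all dimensions are positive.
DestRect FitVideo(int videoW, int videoH, int windowW, int windowH, FitMode mode) {
    double scaleX = static_cast<double>(windowW) / videoW;
    double scaleY = static_cast<double>(windowH) / videoH;

    double smaller = (scaleX < scaleY) ? scaleX : scaleY;
    double larger = (scaleX < scaleY) ? scaleY : scaleX;

    // Smaller factor: whole frame fits, bars fill the rest.
    // Larger factor: window is covered, overflow is cropped.
    double scale = (mode == FitMode::Letterbox) ? smaller : larger;

    int w = static_cast<int>(std::lround(videoW * scale));
    int h = static_cast<int>(std::lround(videoH * scale));

    // Center the result; a negative offset means that edge is cropped
    return { (windowW - w) / 2, (windowH - h) / 2, w, h };
}
```

For a 1280x720 frame in an 800x800 window, `Letterbox` gives 800x450 with 175-pixel bars above and below, while `CropToFill` gives 1422x800 with 311 pixels cut from each side.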

### Resolution Options

| Option | Resolution |
|--------|------------|
| `ZoomVideoSDKResolution_90P` | 160x90 |
| `ZoomVideoSDKResolution_180P` | 320x180 |
| `ZoomVideoSDKResolution_360P` | 640x360 |
| `ZoomVideoSDKResolution_720P` | 1280x720 |
| `ZoomVideoSDKResolution_1080P` | 1920x1080 |
| `ZoomVideoSDKResolution_Auto` | SDK chooses (recommended) |
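
If you pick a fixed resolution instead of `Auto`, one reasonable policy is the smallest option that still covers the view. This is a minimal sketch using the sizes from the table; `ResolutionInfo` and `SmallestCovering` are hypothetical names, and the policy is an assumption rather than what `Auto` does internally.

```cpp
#include <array>

// Hypothetical lookup entry mirroring the resolution table
struct ResolutionInfo {
    const char* name;
    int width;
    int height;
};

// Sorted from smallest to largest
const std::array<ResolutionInfo, 5> kResolutions = {{
    { "ZoomVideoSDKResolution_90P",   160,  90   },
    { "ZoomVideoSDKResolution_180P",  320,  180  },
    { "ZoomVideoSDKResolution_360P",  640,  360  },
    { "ZoomVideoSDKResolution_720P",  1280, 720  },
    { "ZoomVideoSDKResolution_1080P", 1920, 1080 },
}};

// Assumed policy: first entry at least as large as the view, else the largest
const ResolutionInfo& SmallestCovering(int viewW, int viewH) {
    for (const ResolutionInfo& r : kResolutions) {
        if (r.width >= viewW && r.height >= viewH) return r;
    }
    return kResolutions.back();
}
```

A 600x300 gallery tile maps to 360P, the smallest option that covers it.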

### Advantages

- **Best quality** - Hardware-accelerated rendering
- **No artifacts** - Avoids the tearing that manual rendering can introduce
- **Simple code** - 3 lines to subscribe
- **Better performance** - No CPU-intensive YUV conversion in your code
- **Automatic scaling** - SDK handles window resizing
- **Aspect ratio** - Built-in handling

### Disadvantages

- No access to raw frames
- Can't apply custom effects
- Can't process video for AI/ML

---

## Raw Data Pipe (Self-Rendered)

### How It Works

```
IZoomVideoSDKUser
    └── GetVideoPipe()
        └── IZoomVideoSDKRawDataPipe
            └── subscribe(resolution, delegate)
                └── Your IZoomVideoSDKRawDataPipeDelegate
                    └── onRawDataFrameReceived(YUVRawDataI420*)
                        └── You convert YUV→RGB and render
```
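
An I420 frame stores a full-resolution Y (luma) plane plus U and V (chroma) planes subsampled by 2 in each direction. The sketch below computes the plane sizes, assuming tightly packed rows with no padding; `I420Layout` and `ComputeI420Layout` are hypothetical names.

```cpp
#include <cstddef>

// Hypothetical struct: byte count of each plane
struct I420Layout {
    std::size_t ySize;
    std::size_t uSize;
    std::size_t vSize;

    std::size_t Total() const { return ySize + uSize + vSize; }
};

// Assumes 8 bits per sample and no row padding
I420Layout ComputeI420Layout(int width, int height) {
    std::size_t w = static_cast<std::size_t>(width);
    std::size_t h = static_cast<std::size_t>(height);

    // One U and one V sample per 2x2 block of pixels, rounded up for odd sizes
    std::size_t chroma = ((w + 1) / 2) * ((h + 1) / 2);

    return { w * h, chroma, chroma };
}
```

At 1280x720 this gives 921,600 bytes of Y and 230,400 bytes each of U and V. The 1,382,400-byte total is half the size of the same frame as 24-bit RGB.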

### Code Example

```cpp
// Implement delegate to receive frames
class VideoRenderer : public IZoomVideoSDKRawDataPipeDelegate {
public:
    void onRawDataFrameReceived(YUVRawDataI420* data) override {
        if (!data) return;
        
        int width = data->GetStreamWidth();
        int height = data->GetStreamHeight();
        
        char* yBuffer = data->GetYBuffer();
        char* uBuffer = data->GetUBuffer();
        char* vBuffer = data->GetVBuffer();
        
        // Convert YUV420 to RGB
        ConvertYUVToRGB(yBuffer, uBuffer, vBuffer, width, height);
        
        // Render to window (GDI, DirectX, OpenGL, etc.)
        RenderToWindow(rgbBuffer, width, height);
    }
    
    void onRawDataStatusChanged(RawDataStatus status) override {
        if (status == RawData_On) {
            std::cout << "Video started" << std::endl;
        } else {
            std::cout << "Video stopped" << std::endl;
        }
    }
};

// Subscribe to raw frames
IZoomVideoSDKRawDataPipe* pipe = user->GetVideoPipe();
VideoRenderer* renderer = new VideoRenderer();
pipe->subscribe(ZoomVideoSDKResolution_720P, renderer);

// To stop
pipe->unSubscribe(renderer);
```

### YUV420 to RGB Conversion

```cpp
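// Assumes even width and height, and tightly packed planes (no row padding).
// rgbBuffer must hold width * height * 3 bytes.
void ConvertYUV420ToRGB(char* yBuffer, char* uBuffer, char* vBuffer,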
                        int width, int height, unsigned char* rgbBuffer) {
    for (int y = 0; y < height; y++) {
        for (int x = 0; x < width; x++) {
            int yIndex = y * width + x;
            int uvIndex = (y / 2) * (width / 2) + (x / 2);
            
            int Y = (unsigned char)yBuffer[yIndex];
            int U = (unsigned char)uBuffer[uvIndex];
            int V = (unsigned char)vBuffer[uvIndex];
            
            // ITU-R BT.601 limited-range conversion (coefficients scaled by 256)
            int C = Y - 16;
            int D = U - 128;
            int E = V - 128;
            
            int R = (298 * C + 409 * E + 128) >> 8;
            int G = (298 * C - 100 * D - 208 * E + 128) >> 8;
            int B = (298 * C + 516 * D + 128) >> 8;
            
            // Clamp to [0, 255]
            R = (R < 0) ? 0 : (R > 255) ? 255 : R;
            G = (G < 0) ? 0 : (G > 255) ? 255 : G;
            B = (B < 0) ? 0 : (B > 255) ? 255 : B;
            
            // Store as BGR (byte order of a 24-bit Windows DIB)
            rgbBuffer[yIndex * 3 + 0] = (unsigned char)B;
            rgbBuffer[yIndex * 3 + 1] = (unsigned char)G;
            rgbBuffer[yIndex * 3 + 2] = (unsigned char)R;
        }
    }
}
```
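
The constants 298, 409, 100, 208, and 516 can be derived from the BT.601 luma weights (Kr = 0.299, Kb = 0.114), the limited-range spans (219 levels for Y, 224 for U/V), and the scale factor of 256. This sketch reproduces them; `FixedPointCoeffs` and `DeriveLimitedRangeCoeffs` are hypothetical names.

```cpp
#include <cmath>

// Hypothetical struct: integer coefficients for use with ">> 8"
struct FixedPointCoeffs {
    long y;   // Multiplies C in R, G, and B
    long rV;  // Multiplies E in R
    long gU;  // Multiplies D in G (subtracted)
    long gV;  // Multiplies E in G (subtracted)
    long bU;  // Multiplies D in B
};

FixedPointCoeffs DeriveLimitedRangeCoeffs(double kr, double kb) {
    double kg = 1.0 - kr - kb;

    // Expand Y (16-235) and U/V (16-240) to 0-255, then scale by 256
    double lumaScale = 255.0 / 219.0 * 256.0;
    double chromaScale = 255.0 / 224.0 * 256.0;

    return {
        std::lround(lumaScale),
        std::lround(2.0 * (1.0 - kr) * chromaScale),
        std::lround(2.0 * kb * (1.0 - kb) / kg * chromaScale),
        std::lround(2.0 * kr * (1.0 - kr) / kg * chromaScale),
        std::lround(2.0 * (1.0 - kb) * chromaScale),
    };
}
```

Passing the BT.709 weights (Kr = 0.2126, Kb = 0.0722) yields 298, 459, 55, 136, and 541 instead. If colors look slightly off, a mismatched matrix or range is worth checking.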

### GDI Rendering

```cpp
#include <windows.h>

void RenderToWindow(unsigned char* rgbBuffer, int width, int height, HWND hwnd) {
    HDC hdc = GetDC(hwnd);
    if (!hdc) return;
    
    BITMAPINFO bmi = {};
    bmi.bmiHeader.biSize = sizeof(BITMAPINFOHEADER);
    bmi.bmiHeader.biWidth = width;
    bmi.bmiHeader.biHeight = -height;  // Negative for top-down
    bmi.bmiHeader.biPlanes = 1;
    bmi.bmiHeader.biBitCount = 24;     // Rows must be 4-byte aligned
    bmi.bmiHeader.biCompression = BI_RGB;
    
    RECT rect;
    GetClientRect(hwnd, &rect);
    
    // The default mode (BLACKONWHITE) distorts colors when shrinking
    SetStretchBltMode(hdc, COLORONCOLOR);
    
    StretchDIBits(hdc,
        0, 0, rect.right, rect.bottom,  // Destination
        0, 0, width, height,             // Source
        rgbBuffer, &bmi,
        DIB_RGB_COLORS, SRCCOPY);
    
    ReleaseDC(hwnd, hdc);
}
```
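
GDI expects each DIB row to start on a 4-byte boundary, but the converter writes rows of exactly `width * 3` bytes. The two match when the width is a multiple of 4 (true for every size in the resolution table); other widths would render skewed. A minimal sketch of padding the rows, with `DibStride` and `PadRowsForDib` as hypothetical helpers:

```cpp
#include <cstddef>
#include <cstring>
#include <vector>

// Hypothetical helper: bytes per DIB row, rounded up to a multiple of 4
std::size_t DibStride(int width, int bitsPerPixel) {
    return (static_cast<std::size_t>(width) * bitsPerPixel + 31) / 32 * 4;
}

// Hypothetical helper: copies packed 24-bit rows into a 4-byte-aligned buffer
std::vector<unsigned char> PadRowsForDib(const unsigned char* packed,
                                         int width, int height) {
    std::size_t srcStride = static_cast<std::size_t>(width) * 3;
    std::size_t dstStride = DibStride(width, 24);

    // Padding bytes stay zero
    std::vector<unsigned char> padded(dstStride * height, 0);
    for (int row = 0; row < height; row++) {
        std::memcpy(padded.data() + row * dstStride,
                    packed + row * srcStride, srcStride);
    }
    return padded;
}
```

To avoid the extra copy, allocate the RGB buffer with `DibStride` and have the converter write each row at that offset.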

### Advantages

- Full access to raw YUV frames
- Can apply custom video effects
- Can process for AI/ML
- Can record to custom formats
- Can composite multiple streams
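
Some effects can be applied directly to the YUV planes, before any RGB conversion. This sketch shows two simple ones, assuming the planes have been copied into your own buffers and use limited-range luma; `ApplyGrayscale` and `AdjustBrightness` are hypothetical names.

```cpp
#include <algorithm>
#include <vector>

// Hypothetical effect: 128 is neutral chroma, so the converted R, G, and B are equal
void ApplyGrayscale(std::vector<unsigned char>& uPlane,
                    std::vector<unsigned char>& vPlane) {
    std::fill(uPlane.begin(), uPlane.end(), static_cast<unsigned char>(128));
    std::fill(vPlane.begin(), vPlane.end(), static_cast<unsigned char>(128));
}

// Hypothetical effect: shifts luma and clamps to the assumed 16-235 range
void AdjustBrightness(std::vector<unsigned char>& yPlane, int delta) {
    for (unsigned char& sample : yPlane) {
        int value = sample + delta;
        value = (value < 16) ? 16 : (value > 235) ? 235 : value;
        sample = static_cast<unsigned char>(value);
    }
}
```

Each effect touches only the planes it needs, so it processes fewer bytes than the same operation on an RGB buffer.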

### Disadvantages

- **CPU intensive** - YUV conversion can cause frame drops
- **Artifacts** - Manual rendering may show tearing
- **Complex** - More code to maintain
- **Performance** - Slower than Canvas API

---

## Comparison Table

| Aspect | Canvas API | Raw Data Pipe |
|--------|------------|---------------|
| **Complexity** | 3 lines of code | 50+ lines of code |
| **Performance** | Hardware-accelerated | CPU-bound |
| **Quality** | Professional | Depends on implementation |
| **Frame Access** | No | Yes (YUV420) |
| **Custom Effects** | No | Yes |
| **AI Processing** | No | Yes |
| **Custom Recording** | No | Yes |
| **Recommended For** | Standard apps | Advanced processing |

---

## Hybrid Approach

You can use **both** simultaneously:

```cpp
// Use Canvas for display
user->GetVideoCanvas()->subscribeWithView(displayHwnd, aspect, resolution);

// Use Raw Data for processing (frames are delivered to your delegate)
user->GetVideoPipe()->subscribe(ZoomVideoSDKResolution_360P, processingDelegate);
```

**Tip**: Use a lower resolution for the Raw Data subscription to reduce CPU load.

---

## Performance Considerations

### Canvas API
- Zero CPU overhead for rendering
- SDK handles all optimization
- Scales automatically with window resize

### Raw Data Pipe
- YUV conversion: ~5-10ms per frame at 720p, depending on hardware
- Memory allocation: Reuse pre-allocated buffers instead of allocating per frame
- Threading: Move conversion off the UI thread
- Frame drops: Expect some at high resolutions
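
One way to move conversion to a worker thread is a single-slot handoff: the callback copies the frame and returns, and the worker always takes the newest frame. This is a minimal sketch; `I420Frame`, `CopyFrame`, and `LatestFrameSlot` are hypothetical names.

```cpp
#include <condition_variable>
#include <cstddef>
#include <mutex>
#include <utility>
#include <vector>

// Hypothetical owned copy of one frame
struct I420Frame {
    int width = 0;
    int height = 0;
    std::vector<char> y, u, v;
};

// Assumes even dimensions and tightly packed planes
I420Frame CopyFrame(const char* y, const char* u, const char* v, int w, int h) {
    std::size_t ySize = static_cast<std::size_t>(w) * h;
    std::size_t uvSize = ySize / 4;
    I420Frame frame;
    frame.width = w;
    frame.height = h;
    frame.y.assign(y, y + ySize);
    frame.u.assign(u, u + uvSize);
    frame.v.assign(v, v + uvSize);
    return frame;
}

// Hypothetical single-slot queue that keeps only the newest frame
class LatestFrameSlot {
public:
    // Producer side: overwrites any frame the worker has not taken yet
    void Publish(I420Frame frame) {
        {
            std::lock_guard<std::mutex> lock(mutex);
            if (hasFrame) dropped++;
            slot = std::move(frame);
            hasFrame = true;
        }
        ready.notify_one();
    }

    // Worker side: blocks for a frame; returns false once stopped and empty
    bool WaitTake(I420Frame& out) {
        std::unique_lock<std::mutex> lock(mutex);
        ready.wait(lock, [this] { return hasFrame || stopped; });
        if (!hasFrame) return false;
        out = std::move(slot);
        hasFrame = false;
        return true;
    }

    // Wakes the worker so it can exit
    void Stop() {
        {
            std::lock_guard<std::mutex> lock(mutex);
            stopped = true;
        }
        ready.notify_all();
    }

    int Dropped() const {
        std::lock_guard<std::mutex> lock(mutex);
        return dropped;
    }

private:
    mutable std::mutex mutex;
    std::condition_variable ready;
    I420Frame slot;
    bool hasFrame = false;
    bool stopped = false;
    int dropped = 0;
};
```

Call `Publish(CopyFrame(...))` from `onRawDataFrameReceived` and loop on `WaitTake` in the worker. Dropping stale frames keeps latency and memory bounded, which suits display; a recorder that needs every frame would use a queue instead.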

### Optimization Tips for Raw Data

```cpp
// Pre-allocate buffers
class OptimizedRenderer : public IZoomVideoSDKRawDataPipeDelegate {
    unsigned char* rgbBuffer = nullptr;
    int bufferWidth = 0;
    int bufferHeight = 0;
    
    void onRawDataFrameReceived(YUVRawDataI420* data) override {
        int w = data->GetStreamWidth();
        int h = data->GetStreamHeight();
        
        // Reallocate only if resolution changed
        if (w != bufferWidth || h != bufferHeight) {
            delete[] rgbBuffer;
            rgbBuffer = new unsigned char[w * h * 3];
            bufferWidth = w;
            bufferHeight = h;
        }
        
        // Convert and render
        ConvertYUV420ToRGB(..., rgbBuffer);
        RenderToWindow(rgbBuffer, w, h);
    }
};
```

---

## Related Documentation

- [Video Rendering Example](../examples/video-rendering.md) - Canvas API code
- [Raw Video Capture Example](../examples/raw-video-capture.md) - Raw Data code
- [Singleton Hierarchy](singleton-hierarchy.md) - Canvas/Pipe navigation
- [API Reference](../references/windows-reference.md) - Method details

---

**TL;DR**: Use Canvas API for standard video display. Use Raw Data Pipe only when you need frame-level access for AI, effects, or custom recording.
