# SDK Architecture Pattern

## The Universal Formula

The Zoom Video SDK follows a **consistent architecture**. Audio, video, chat, screen share, and the command channel all use the same three steps:

```
┌─────────────────────────────────────────────────────────────────┐
│                    UNIVERSAL 3-STEP PATTERN                     │
├─────────────────────────────────────────────────────────────────┤
│ 1. GET SINGLETON      → SDK, helpers, session, users            │
│ 2. IMPLEMENT DELEGATE → Event callbacks (IZoomVideoSDKDelegate) │
│ 3. SUBSCRIBE & USE    → Call methods, receive events            │
└─────────────────────────────────────────────────────────────────┘
```

**Once you understand this pattern, a new feature comes down to finding its helper and its callbacks.**

---

## Step 1: Get Singleton

The SDK exposes a tree of objects that it owns: one root, one helper per feature, one session, and one object per user. Start at the root and navigate to what you need:

```cpp
// Root singleton
IZoomVideoSDK* sdk = CreateZoomVideoSDKObj();

// Level 1: Helpers (actions YOU perform: start/stop your streams, send chat)
IZoomVideoSDKVideoHelper* videoHelper = sdk->getVideoHelper();
IZoomVideoSDKAudioHelper* audioHelper = sdk->getAudioHelper();
IZoomVideoSDKShareHelper* shareHelper = sdk->getShareHelper();
IZoomVideoSDKChatHelper* chatHelper = sdk->getChatHelper();

// Level 2: Session
IZoomVideoSDKSession* session = sdk->getSessionInfo();

// Level 3: Users
IZoomVideoSDKUser* myself = session->getMyself();
IVideoSDKVector<IZoomVideoSDKUser*>* remoteUsers = session->getRemoteUsers();

// Level 4: Canvas/Pipe (per user: myself or any entry of remoteUsers)
IZoomVideoSDKUser* user = myself;
IZoomVideoSDKCanvas* canvas = user->GetVideoCanvas();
IZoomVideoSDKRawDataPipe* pipe = user->GetVideoPipe();
```

**Key insight**: You don't construct these objects. You navigate to them.
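
A minimal sketch of this navigation model, using hypothetical stand-in types (`FakeSdk`, `FakeSession`, `FakeUser`, `findMyself`) rather than the real SDK. Each hop is checked before the next one.

```cpp
#include <string>

// Hypothetical stand-ins for the SDK tree; none of these are real SDK types.
struct FakeUser {
    std::string name;
};

class FakeSession {
public:
    FakeUser* getMyself() { return &self_; }  // Non-owning pointer

private:
    FakeUser self_{"Bot"};
};

class FakeSdk {
public:
    FakeSession* getSessionInfo() { return &session_; }

private:
    FakeSession session_;
};

// Hypothetical helper: navigate from the root, checking each hop.
FakeUser* findMyself(FakeSdk& sdk) {
    FakeSession* session = sdk.getSessionInfo();
    return session ? session->getMyself() : nullptr;
}
```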

---

## Step 2: Implement Delegate

The SDK delivers events through the **observer pattern**. Implement `IZoomVideoSDKDelegate` to receive them:

```cpp
#include <iostream>  // std::cout, std::wcout

class MyDelegate : public IZoomVideoSDKDelegate {
public:
    // Session lifecycle
    void onSessionJoin() override {
        std::cout << "Joined session!" << std::endl;
        // Safe to start video, subscribe to users, etc.
    }
    
    void onSessionLeave() override {
        std::cout << "Left session" << std::endl;
    }
    
    // User events
    void onUserJoin(IZoomVideoSDKUserHelper* helper,
                    IVideoSDKVector<IZoomVideoSDKUser*>* userList) override {
        // New users joined - but don't subscribe to video yet!
    }
    
    void onUserVideoStatusChanged(IZoomVideoSDKVideoHelper* helper,
                                  IVideoSDKVector<IZoomVideoSDKUser*>* userList) override {
        // Fires when video status changes; subscribe only if video is on.
        // hwnd, aspect, and resolution are supplied by your application.
        for (int i = 0; i < userList->GetCount(); i++) {
            IZoomVideoSDKUser* user = userList->GetItem(i);
            if (user->GetVideoPipe()->getVideoStatus().isOn) {
                user->GetVideoCanvas()->subscribeWithView(hwnd, aspect, resolution);
            }
        }
    }
    
    // Chat events
    void onChatNewMessageNotify(IZoomVideoSDKChatHelper* helper,
                                IZoomVideoSDKChatMessage* msg) override {
        std::wcout << L"Chat: " << msg->getContent() << std::endl;
    }
    
    // Share events
    void onUserShareStatusChanged(IZoomVideoSDKShareHelper* helper,
                                  IZoomVideoSDKUser* user,
                                  IZoomVideoSDKShareAction* shareAction) override {
        // Subscribe to the remote user's screen share (shareHwnd is your window)
        shareAction->subscribeWithView(shareHwnd, ZoomVideoSDKVideoAspect_Original);
    }
    
    // ... 80+ more callbacks (implement as empty if not needed)
    void onError(ZoomVideoSDKErrors errorCode, int detailErrorCode) override {}
    void onUserLeave(IZoomVideoSDKUserHelper*, IVideoSDKVector<IZoomVideoSDKUser*>*) override {}
    // etc.
};
```

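**Key insight**: All 80+ methods must be implemented, even if empty. A single missing pure virtual override leaves the class abstract, and `new MyDelegate()` will not compile.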
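
One way to keep the empty overrides out of your application code is a no-op base class. The sketch below uses a hypothetical three-method interface (`IFakeDelegate`) in place of the real delegate; `NoOpDelegate`, `LoggingDelegate`, and `notifyJoin` are also illustrative names.

```cpp
#include <cassert>
#include <string>
#include <type_traits>
#include <vector>

// Hypothetical, shortened stand-in for IZoomVideoSDKDelegate.
class IFakeDelegate {
public:
    virtual ~IFakeDelegate() = default;
    virtual void onSessionJoin() = 0;
    virtual void onSessionLeave() = 0;
    virtual void onError(int errorCode, int detailErrorCode) = 0;
};

// Write every empty override once, in one place.
class NoOpDelegate : public IFakeDelegate {
public:
    void onSessionJoin() override {}
    void onSessionLeave() override {}
    void onError(int, int) override {}
};

// Application delegates override only the events they handle.
class LoggingDelegate : public NoOpDelegate {
public:
    void onSessionJoin() override { log.push_back("joined"); }
    std::vector<std::string> log;
};

// Fails at compile time if NoOpDelegate is missing an override.
static_assert(!std::is_abstract<NoOpDelegate>::value,
              "NoOpDelegate must override every pure virtual callback");

// Hypothetical dispatcher: calls through the interface, as an SDK would.
void notifyJoin(IFakeDelegate* delegate) {
    assert(delegate != nullptr);
    delegate->onSessionJoin();
}
```

If a later interface version adds callbacks, only the base class needs new stubs.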

---

## Step 3: Subscribe & Use

Register your delegate and call methods:

```cpp
// Register delegate BEFORE joining
sdk->addListener(new MyDelegate());

// Initialize
ZoomVideoSDKInitParams initParams;
initParams.domain = L"https://zoom.us";
initParams.videoRawDataMemoryMode = ZoomVideoSDKRawDataMemoryModeHeap;
sdk->initialize(initParams);

// Join session
ZoomVideoSDKSessionContext context;
context.sessionName = L"my-session";
context.userName = L"Bot";
context.token = L"your-jwt-token";
context.audioOption.connect = false;  // Connect audio in onSessionJoin
sdk->joinSession(context);

// In onSessionJoin callback:
void onSessionJoin() override {
    // Start audio
    sdk->getAudioHelper()->startAudio();
    
    // Start video
    sdk->getVideoHelper()->startVideo();
    
    // Subscribe to self video
    IZoomVideoSDKUser* myself = sdk->getSessionInfo()->getMyself();
    myself->GetVideoCanvas()->subscribeWithView(selfHwnd, aspect, resolution);
}
```
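
The ordering rules can be modeled with a small sketch. `FakeSdk`, `Listener`, and `MediaStarter` are hypothetical, and the fake delivers `onSessionJoin` synchronously for simplicity, whereas the real callback arrives later through the message loop.

```cpp
#include <cassert>
#include <string>
#include <vector>

// Hypothetical one-callback listener interface.
struct Listener {
    virtual ~Listener() = default;
    virtual void onSessionJoin() = 0;
};

// Hypothetical SDK stand-in that records the media calls it receives.
class FakeSdk {
public:
    void initialize() { initialized_ = true; }

    void addListener(Listener* listener) {
        assert(listener != nullptr);
        listeners_.push_back(listener);
    }

    // Assumption: joining fails before initialize().
    // Simplification: the join event fires immediately.
    bool joinSession() {
        if (!initialized_) return false;
        for (Listener* listener : listeners_) listener->onSessionJoin();
        return true;
    }

    void startAudio() { calls.push_back("startAudio"); }
    void startVideo() { calls.push_back("startVideo"); }

    std::vector<std::string> calls;

private:
    bool initialized_ = false;
    std::vector<Listener*> listeners_;
};

// Starts media only after the join event arrives.
class MediaStarter : public Listener {
public:
    explicit MediaStarter(FakeSdk& sdk) : sdk_(sdk) {}
    void onSessionJoin() override {
        sdk_.startAudio();
        sdk_.startVideo();
    }

private:
    FakeSdk& sdk_;
};
```

A listener added after the join event has been delivered never sees it, so audio and video would never start.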

---

## Pattern Applied to Every Feature

### Audio

```cpp
// Get singleton
IZoomVideoSDKAudioHelper* audioHelper = sdk->getAudioHelper();

// Use
audioHelper->startAudio();
audioHelper->muteAudio(user);
audioHelper->unmuteAudio(user);

// Events arrive in delegate
void onUserAudioStatusChanged(...) override { }
```

### Video

```cpp
// Get singleton
IZoomVideoSDKVideoHelper* videoHelper = sdk->getVideoHelper();

// Use
videoHelper->startVideo();
videoHelper->stopVideo();
videoHelper->switchCamera(deviceId);

// Subscribe to user's video
user->GetVideoCanvas()->subscribeWithView(hwnd, aspect, resolution);

// Events arrive in delegate
void onUserVideoStatusChanged(...) override { }
```
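
A status callback may report the same user more than once, so it can help to track who is already subscribed. This is a sketch under that assumption; `VideoSubscriptions` and its string user IDs are hypothetical, and the two callbacks stand in for your own subscribe and unsubscribe code.

```cpp
#include <cassert>
#include <functional>
#include <set>
#include <string>
#include <utility>

// Hypothetical bookkeeping class; not part of the SDK.
class VideoSubscriptions {
public:
    using Action = std::function<void(const std::string&)>;

    VideoSubscriptions(Action subscribe, Action unsubscribe)
        : subscribe_(std::move(subscribe)), unsubscribe_(std::move(unsubscribe)) {
        assert(subscribe_ && unsubscribe_);
    }

    // Call once per user from onUserVideoStatusChanged.
    void onVideoStatus(const std::string& userId, bool isOn) {
        if (isOn) {
            // insert().second is true only for a user not already tracked.
            if (active_.insert(userId).second) subscribe_(userId);
        } else if (active_.erase(userId) > 0) {
            unsubscribe_(userId);
        }
    }

    // Call from onUserLeave; treated the same as video turning off.
    void onUserLeave(const std::string& userId) { onVideoStatus(userId, false); }

private:
    Action subscribe_;
    Action unsubscribe_;
    std::set<std::string> active_;
};
```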

### Chat

```cpp
// Get singleton
IZoomVideoSDKChatHelper* chatHelper = sdk->getChatHelper();

// Use
chatHelper->sendChatToAll(L"Hello everyone!");
chatHelper->sendChatToUser(user, L"Private message");

// Events arrive in delegate
void onChatNewMessageNotify(...) override { }
```

### Screen Share

```cpp
// Get singleton
IZoomVideoSDKShareHelper* shareHelper = sdk->getShareHelper();

// Use (start YOUR share)
shareHelper->startShareScreen(monitorId);
shareHelper->stopShare();

// Subscribe to REMOTE share (in callback)
void onUserShareStatusChanged(..., IZoomVideoSDKShareAction* shareAction) override {
    shareAction->subscribeWithView(hwnd, aspect);
}
```

### Command Channel

```cpp
// Get singleton
IZoomVideoSDKCmdChannel* cmdChannel = sdk->getCmdChannel();

// Use
cmdChannel->sendCommandToAll(L"custom-data");
cmdChannel->sendCommand(user, L"private-data");

// Events arrive in delegate
void onCommandReceived(IZoomVideoSDKUser* sender, const zchar_t* cmd) override { }
```
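
The channel carries plain strings, so the message format is up to your application. A minimal sketch, assuming a hypothetical `name:payload` format and treating `zchar_t` as `wchar_t` (consistent with the `L"..."` literals used here); `CommandRouter` is an illustrative name.

```cpp
#include <cassert>
#include <functional>
#include <map>
#include <string>
#include <utility>

// Hypothetical router for commands in an assumed "name:payload" format.
class CommandRouter {
public:
    using Handler = std::function<void(const std::wstring&)>;

    void on(const std::wstring& name, Handler handler) {
        assert(handler != nullptr);
        handlers_[name] = std::move(handler);
    }

    // Call from onCommandReceived. Returns false for null or unknown commands.
    bool dispatch(const wchar_t* raw) const {
        if (raw == nullptr) return false;
        const std::wstring text(raw);

        // Split at the first colon; no colon means an empty payload.
        const std::wstring::size_type sep = text.find(L':');
        const std::wstring name = text.substr(0, sep);
        const std::wstring payload =
            (sep == std::wstring::npos) ? std::wstring() : text.substr(sep + 1);

        const auto it = handlers_.find(name);
        if (it == handlers_.end()) return false;
        it->second(payload);
        return true;
    }

private:
    std::map<std::wstring, Handler> handlers_;
};
```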

---

## Why This Pattern Works

| Aspect | Design Choice | Benefit |
|--------|---------------|---------|
| **Singletons** | One instance per feature | You never construct or delete helpers |
| **Observer** | Delegate callbacks | Decoupled, event-driven code |
| **Navigation** | Tree structure | Predictable access patterns |
| **Consistency** | Same pattern everywhere | Learn once, apply everywhere |
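
The "decoupled" benefit can be taken a step further by keeping the delegate thin and forwarding each event to whichever components register for it. This is a sketch of one possible design, not an SDK facility; `Signal` and `ForwardingDelegate` are hypothetical, and the chat callback is simplified to take the message text.

```cpp
#include <cassert>
#include <functional>
#include <string>
#include <utility>
#include <vector>

// Hypothetical one-to-many event source.
template <typename... Args>
class Signal {
public:
    using Slot = std::function<void(Args...)>;

    void connect(Slot slot) {
        assert(slot != nullptr);
        slots_.push_back(std::move(slot));
    }

    // Calls every connected slot in registration order.
    void notify(Args... args) const {
        for (const Slot& slot : slots_) slot(args...);
    }

private:
    std::vector<Slot> slots_;
};

// Hypothetical delegate that holds no feature logic of its own.
class ForwardingDelegate {
public:
    Signal<> sessionJoined;
    Signal<const std::wstring&> chatReceived;

    void onSessionJoin() { sessionJoined.notify(); }
    void onChatNewMessageNotify(const std::wstring& text) { chatReceived.notify(text); }
};
```

The UI, a logger, and a bot can each connect to `chatReceived` without knowing about one another.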

---

## Common Mistakes

### Mistake 1: Subscribing Too Early

```cpp
// WRONG - video not ready
void onUserJoin(...) {
    user->GetVideoCanvas()->subscribeWithView(hwnd, ...);  // Error!
}

// CORRECT - wait for video status
void onUserVideoStatusChanged(...) {
    if (user->GetVideoPipe()->getVideoStatus().isOn) {
        user->GetVideoCanvas()->subscribeWithView(hwnd, ...);
    }
}
```
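
A small model of the timing problem, assuming a subscribe call is rejected while the user's video is off. `FakeUser`, `subscribeAll`, and `subscribeReady` are hypothetical names, not SDK APIs.

```cpp
#include <cassert>
#include <vector>

// Hypothetical user; assumes subscribing fails until video is on.
struct FakeUser {
    bool videoOn = false;
    bool subscribed = false;

    bool subscribe() {
        if (!videoOn) return false;
        subscribed = true;
        return true;
    }
};

// Models the WRONG handler: tries everyone and returns the failure count.
int subscribeAll(const std::vector<FakeUser*>& users) {
    int failures = 0;
    for (FakeUser* user : users) {
        assert(user != nullptr);
        if (!user->subscribe()) ++failures;
    }
    return failures;
}

// Models the CORRECT handler: skips users whose video is off.
int subscribeReady(const std::vector<FakeUser*>& users) {
    int failures = 0;
    for (FakeUser* user : users) {
        assert(user != nullptr);
        if (user->videoOn && !user->subscribe()) ++failures;
    }
    return failures;
}
```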

### Mistake 2: Missing Message Loop

```cpp
// WRONG - callbacks never fire
sdk->joinSession(context);
while (true) { Sleep(100); }  // No message pump!

// CORRECT - process Windows messages so callbacks are dispatched
bool done = false;  // Set to true from your shutdown path
while (!done) {
    MSG msg;
    while (PeekMessage(&msg, NULL, 0, 0, PM_REMOVE)) {
        TranslateMessage(&msg);
        DispatchMessage(&msg);
    }
    Sleep(10);
}
```
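
To see why sleeping is not enough, the sketch below models the message queue portably. It assumes callbacks are queued and run only when the thread drains the queue; `FakeMessageQueue` and `FakeSdk` are hypothetical, with `pump()` playing the role of the `PeekMessage`/`DispatchMessage` loop.

```cpp
#include <cassert>
#include <deque>
#include <functional>
#include <utility>

// Hypothetical, single-threaded model of a thread message queue.
class FakeMessageQueue {
public:
    void post(std::function<void()> message) {
        assert(message != nullptr);
        pending_.push_back(std::move(message));
    }

    // Runs queued messages until none remain; returns how many ran.
    int pump() {
        int handled = 0;
        while (!pending_.empty()) {
            // Pop before running so a handler can safely post new messages.
            std::function<void()> message = std::move(pending_.front());
            pending_.pop_front();
            message();
            ++handled;
        }
        return handled;
    }

private:
    std::deque<std::function<void()>> pending_;
};

// Hypothetical SDK stand-in: joinSession() only queues the callback.
class FakeSdk {
public:
    explicit FakeSdk(FakeMessageQueue& queue) : queue_(queue) {}
    void joinSession(std::function<void()> onSessionJoin) {
        queue_.post(std::move(onSessionJoin));
    }

private:
    FakeMessageQueue& queue_;
};
```

In this model `joinSession()` returns with the callback still pending, and it stays pending until `pump()` runs.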

### Mistake 3: Using Helpers for Remote Users

```cpp
// WRONG for viewing remote video - these calls affect YOUR stream only
sdk->getVideoHelper()->startVideo();  // Starts YOUR camera
sdk->getVideoHelper()->stopVideo();   // Stops YOUR camera

// CORRECT - subscribe to remote users via their Canvas
remoteUser->GetVideoCanvas()->subscribeWithView(hwnd, ...);
```

---

## Related Documentation

- [Singleton Hierarchy](singleton-hierarchy.md) - Complete navigation tree
- [Canvas vs Raw Data](canvas-vs-raw-data.md) - Choose rendering approach
- [Delegate Methods](../references/delegate-methods.md) - All 80+ callbacks
- [Session Join Pattern](../examples/session-join-pattern.md) - Working code

---

**TL;DR**: Get singleton → Implement delegate → Subscribe & use. The same three steps apply to every feature above.
