# Singleton Hierarchy: Navigation Guide

## Overview

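The Zoom Video SDK uses a **service locator pattern**: a tree of SDK-owned objects (singleton helpers plus per-user objects) that you navigate from the root SDK object down to a specific feature. Apart from creating the root object and implementing your own delegates, you don't construct objects; you traverse to them.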

```
You want to...              You navigate to...
─────────────────────────────────────────────────────
Start your camera           IZoomVideoSDK → IZoomVideoSDKVideoHelper
Mute a user                 IZoomVideoSDK → IZoomVideoSDKAudioHelper
Subscribe to video          IZoomVideoSDKUser → IZoomVideoSDKCanvas
Get raw YUV frames          IZoomVideoSDKUser → IZoomVideoSDKRawDataPipe
Send chat message           IZoomVideoSDK → IZoomVideoSDKChatHelper
Start screen share          IZoomVideoSDK → IZoomVideoSDKShareHelper
Subscribe to remote share   IZoomVideoSDKShareAction → subscribeWithView()
```
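
A minimal sketch of the ownership model behind this pattern. `MockSdk`, `MockVideoHelper`, and `isOn()` are hypothetical stand-ins, not SDK types, and the sketch assumes the root hands back the same helper instance on every call.

```cpp
#include <cassert>

// Hypothetical stand-in for a helper such as IZoomVideoSDKVideoHelper.
class MockVideoHelper {
public:
    MockVideoHelper(const MockVideoHelper&) = delete;
    void startVideo() { on_ = true; }
    bool isOn() const { return on_; }  // Hypothetical accessor, demo only

private:
    friend class MockSdk;  // Only the root can construct a helper
    MockVideoHelper() = default;
    bool on_ = false;
};

// Hypothetical stand-in for the root IZoomVideoSDK object.
class MockSdk {
public:
    // Returns a non-owning pointer; the root keeps ownership (assumption).
    MockVideoHelper* getVideoHelper() { return &video_; }

private:
    MockVideoHelper video_;
};

// Usage: state set through one lookup is visible through the next.
void locatorExample() {
    MockSdk sdk;
    MockVideoHelper* first = sdk.getVideoHelper();
    first->startVideo();
    assert(sdk.getVideoHelper() == first);
    assert(sdk.getVideoHelper()->isOn());
}
```

Under this model the root owns every helper, so callers look helpers up when needed and never `delete` them.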

---

## Complete Hierarchy (5 Levels Deep)

```
Level 0: Global Factory Function
│
└─► CreateZoomVideoSDKObj() ──────────────────────────────────► IZoomVideoSDK*
    │
    ├─► Level 1: Session & Lifecycle
    │   ├── initialize(params)           → ZoomVideoSDKErrors
    │   ├── joinSession(context)         → IZoomVideoSDKSession*
    │   ├── leaveSession(end)            → ZoomVideoSDKErrors
    │   ├── addListener(delegate)        → void
    │   ├── getSessionInfo()             → IZoomVideoSDKSession*
    │   └── isInSession()                → bool
    │
    ├─► Level 1: Core Helpers (Control YOUR streams)
    │   ├── getVideoHelper()             → IZoomVideoSDKVideoHelper*
    │   │   ├── startVideo() / stopVideo()
    │   │   ├── switchCamera(deviceId)
    │   │   ├── getCameraList()          → IVideoSDKVector<IZoomVideoSDKCameraDevice*>*
    │   │   │   └─► Level 4: IZoomVideoSDKCameraDevice
    │   │   │       ├── getDeviceId()
    │   │   │       ├── getDeviceName()
    │   │   │       └── isSelectedDevice()
    │   │   └── startVideoCanvasPreview(hwnd, aspect, resolution)
    │   │
    │   ├── getAudioHelper()             → IZoomVideoSDKAudioHelper*
    │   │   ├── startAudio() / stopAudio()
    │   │   ├── muteAudio(user) / unmuteAudio(user)
    │   │   ├── getMicList()             → IVideoSDKVector<IZoomVideoSDKMicDevice*>*
    │   │   │   └─► Level 4: IZoomVideoSDKMicDevice
    │   │   ├── getSpeakerList()         → IVideoSDKVector<IZoomVideoSDKSpeakerDevice*>*
    │   │   │   └─► Level 4: IZoomVideoSDKSpeakerDevice
    │   │   └── selectMic() / selectSpeaker()
    │   │
    │   ├── getShareHelper()             → IZoomVideoSDKShareHelper*
    │   │   ├── startShareScreen(monitorId)
    │   │   ├── startShareView(hwnd)
    │   │   ├── startShareComputerAudio()
    │   │   ├── startSharingExternalSource(source)
    │   │   ├── stopShare()
    │   │   ├── isOtherSharing() / isSharingOut()
    │   │   ├── lockShare(lock) / isShareLocked()
    │   │   ├── enableMultiShare(enable)
    │   │   └── getWhiteboardHelper()    → IZoomVideoSDKWhiteboardHelper*
    │   │
    │   ├── getChatHelper()              → IZoomVideoSDKChatHelper*
    │   │   ├── sendChatToAll(message)
    │   │   └── sendChatToUser(user, message)
    │   │
    │   ├── getUserHelper()              → IZoomVideoSDKUserHelper*
    │   │   ├── removeUser(user)
    │   │   ├── makeHost(user)
    │   │   ├── makeManager(user)
    │   │   └── changeName(user, name)
    │   │
    │   ├── getRecordingHelper()         → IZoomVideoSDKRecordingHelper*
    │   │
    │   ├── getCmdChannel()              → IZoomVideoSDKCmdChannel*
    │   │   ├── sendCommand(user, cmd)
    │   │   └── sendCommandToAll(cmd)
    │   │
    │   ├── getLiveStreamHelper()        → IZoomVideoSDKLiveStreamHelper*
    │   │
    │   ├── getPhoneHelper()             → IZoomVideoSDKPhoneHelper*
    │   │
    │   └── getLiveTranscriptionHelper() → IZoomVideoSDKLiveTranscriptionHelper*
    │
    ├─► Level 1: Settings Helpers (Configure devices & behavior)
    │   ├── getAudioSettingHelper()      → IZoomVideoSDKAudioSettingHelper*
    │   │   ├── enableAutoAdjustMicVolume()
    │   │   ├── enableStereoAudio()
    │   │   └── setEchoCancellationLevel()
    │   │
    │   ├── GetAudioDeviceTestHelper()   → IZoomVideoSDKTestAudioDeviceHelper*
    │   │   ├── startMicTest() / stopMicTest()
    │   │   ├── startSpeakerTest() / stopSpeakerTest()
    │   │   └── playMicTest()
    │   │
    │   ├── getVideoSettingHelper()      → IZoomVideoSDKVideoSettingHelper*
    │   │   ├── enableHDVideo()
    │   │   ├── enableMirrorEffect()
    │   │   └── setVideoQualityPreference()
    │   │
    │   └── getShareSettingHelper()      → IZoomVideoSDKShareSettingHelper*
    │       ├── enableGreenBorderWhenSharing()
    │       └── setShareScreenSetting()
    │
    ├─► Level 1: Advanced Helpers (Special features)
    │   ├── getNetworkConnectionHelper() → IZoomVideoSDKNetworkConnectionHelper*
    │   │   └── getNetworkType()
    │   │
    │   ├── getCRCHelper()               → IZoomVideoSDKCRCHelper*
    │   │   └── callCRCDevice(address, protocol)
    │   │
    │   ├── getSubSessionHelper()        → IZoomVideoSDKSubSessionHelper*
    │   │   ├── createSubSession(name)
    │   │   ├── joinSubSession(id)
    │   │   ├── leaveSubSession()
    │   │   └── getSubSessionList()
    │   │
    │   ├── getIncomingLiveStreamHelper()→ IZoomVideoSDKIncomingLiveStreamHelper*
    │   │   ├── bindIncomingLiveStream(streamKeyId)
    │   │   ├── unbindIncomingLiveStream(streamKeyId)
    │   │   └── startIncomingLiveStream(streamKeyId)
    │   │
    │   ├── getBroadcastStreamingController() → IZoomVideoSDKBroadcastStreamingController*
    │   │   ├── startBroadcast()
    │   │   └── stopBroadcast()
    │   │
    │   ├── getBroadcastStreamingViewer()→ IZoomVideoSDKBroadcastStreamingViewer*
    │   │   └── joinBroadcast(channelId)
    │   │
    │   └── getRealTimeMediaStreamsHelper() → IZoomVideoSDKRTMSHelper* (RTMS)
    │       ├── startRealTimeMediaStream()
    │       └── stopRealTimeMediaStream()
    │
    └─► Level 1: Session Object
        │
        └── getSessionInfo()             → IZoomVideoSDKSession*
            ├── getSessionName()
            ├── getSessionID()
            ├── getSessionHost()         → IZoomVideoSDKUser*
            ├── getMyself()              → IZoomVideoSDKUser*
            │   │
            │   └─► Level 3: IZoomVideoSDKUser (LOCAL - yourself)
            │       ├── getUserID() / getUserName()
            │       ├── isHost() / isManager()
            │       ├── getVideoStatus()     → ZoomVideoSDKVideoStatus
            │       ├── getAudioStatus()     → ZoomVideoSDKAudioStatus
            │       │
            │       ├── GetVideoCanvas()     → IZoomVideoSDKCanvas*           [SDK RENDERING]
            │       │   └─► Level 4: Canvas API
            │       │       ├── subscribeWithView(hwnd, aspect, resolution)
            │       │       ├── unSubscribeWithView(hwnd)
            │       │       ├── setAspectMode(aspect)
            │       │       └── setResolution(resolution)
            │       │
            │       ├── GetVideoPipe()       → IZoomVideoSDKRawDataPipe*      [RAW DATA]
            │       │   └─► Level 4: Raw Data Pipe
            │       │       ├── subscribe(resolution, delegate)
            │       │       ├── unSubscribe(delegate)
            │       │       ├── getVideoStatus()
            │       │       │
            │       │       └─► Level 5: IZoomVideoSDKRawDataPipeDelegate (your callback)
            │       │           ├── onRawDataFrameReceived(YUVRawDataI420*)
            │       │           └── onRawDataStatusChanged(status)
            │       │
            │       ├── getShareActionList() → IVideoSDKVector<IZoomVideoSDKShareAction*>*
            │       │   └─► Level 4: IZoomVideoSDKShareAction (for share subscription)
            │       │       ├── getShareCanvas()        → IZoomVideoSDKCanvas*
            │       │       ├── getSharePipe()          → IZoomVideoSDKRawDataPipe*
            │       │       ├── getShareStatus()        → ZoomVideoSDKShareStatus
            │       │       ├── getShareType()          → ZoomVideoSDKShareType
            │       │       ├── getShareSourceId()
            │       │       ├── isAnnotationPrivilegeEnabled()
            │       │       └── getRemoteControlHelper() → IZoomVideoSDKRemoteControlHelper* (Win/Mac)
            │       │
            │       └── getRemoteCameraControlHelper() → IZoomVideoSDKRemoteCameraControlHelper*
            │
            └── getRemoteUsers()         → IVideoSDKVector<IZoomVideoSDKUser*>*
                │
                └─► Level 3: IZoomVideoSDKUser (REMOTE - other participants)
                    ├── [Same methods as local user]
                    ├── GetVideoCanvas()     → Subscribe to their video
                    └── GetVideoPipe()       → Get their raw frames

    ┌─────────────────────────────────────────────────────────────────────────┐
    │  CALLBACK PATH (from IZoomVideoSDKDelegate)                             │
    │                                                                         │
    │  ⚠️ CRITICAL: Share subscription uses IZoomVideoSDKShareAction from     │
    │  callback, NOT user->GetShareCanvas()!                                  │
    │                                                                         │
    │  onUserShareStatusChanged(pShareHelper, pUser, pShareAction)            │
    │      │                                                                  │
    │      └─► IZoomVideoSDKShareAction* (received in callback)               │
    │          ├── getShareCanvas()      → IZoomVideoSDKCanvas*               │
    │          │   ├── subscribeWithView(hwnd, aspect)                        │
    │          │   └── unSubscribeWithView(hwnd)                              │
    │          ├── getSharePipe()        → IZoomVideoSDKRawDataPipe*          │
    │          │   ├── subscribe(resolution, delegate)                        │
    │          │   └── unSubscribe(delegate)                                  │
    │          ├── getShareStatus()      → ZoomVideoSDKShareStatus            │
    │          ├── getShareType()        → ZoomVideoSDKShareType              │
    │          ├── getShareSourceId()                                         │
    │          ├── getShareSourceContentSize() → ZoomVideoSDKViewSize         │
    │          ├── isAnnotationPrivilegeEnabled()                             │
    │          └── getRemoteControlHelper() → IZoomVideoSDKRemoteControlHelper│
    │                                                                         │
    │  Pattern: Subscribe to share in onUserShareStatusChanged callback       │
    │  void onUserShareStatusChanged(..., IZoomVideoSDKShareAction* action) { │
    │      if (action->getShareStatus() == ZoomVideoSDKShareStatus_Start) {   │
    │          action->getShareCanvas()->subscribeWithView(hwnd, aspect);     │
    │      }                                                                  │
    │  }                                                                      │
    └─────────────────────────────────────────────────────────────────────────┘
```
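
Several nodes in the tree (cameras, mics, speakers, share actions, remote users) return an `IVideoSDKVector<T>*`. A minimal sketch of one way to walk such a list, assuming it exposes index-based `GetCount()` / `GetItem(i)` accessors; check the SDK headers for the exact names. `MockVector`, `MockUser`, and `forEachItem` are hypothetical.

```cpp
#include <cassert>
#include <string>
#include <utility>
#include <vector>

// Hypothetical stand-in with the assumed shape of IVideoSDKVector<T>.
template <typename T>
class MockVector {
public:
    explicit MockVector(std::vector<T> items) : items_(std::move(items)) {}
    int GetCount() { return static_cast<int>(items_.size()); }
    T GetItem(int index) { return items_[index]; }

private:
    std::vector<T> items_;
};

// Hypothetical helper: calls fn on each non-null item, tolerates a null list,
// and returns how many items were visited.
template <typename List, typename Fn>
int forEachItem(List* list, Fn fn) {
    if (!list) return 0;
    int visited = 0;
    const int count = list->GetCount();
    for (int i = 0; i < count; ++i) {
        auto item = list->GetItem(i);
        if (item) {
            fn(item);
            ++visited;
        }
    }
    return visited;
}

// Hypothetical stand-in for IZoomVideoSDKUser.
struct MockUser {
    std::string name;
};

// Usage: collect names while skipping a null entry.
void listExample() {
    MockUser alice{"alice"};
    MockUser bob{"bob"};
    MockVector<MockUser*> users(std::vector<MockUser*>{&alice, nullptr, &bob});
    std::string names;
    int visited = forEachItem(&users, [&](MockUser* u) { names += u->name + ";"; });
    assert(visited == 2);
    assert(names == "alice;bob;");
}
```

Templating on the list type lets the same helper serve device lists, user lists, and share action lists.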

---

## Key Differences from Meeting SDK

| Aspect | Meeting SDK | Video SDK |
|--------|-------------|-----------|
| **Root Object** | `IMeetingService` | `IZoomVideoSDK` |
| **Feature Access** | Controllers (`GetMeetingAudioController()`) | Helpers (`getAudioHelper()`) |
| **Video Subscription** | Per-user renderers | Per-user Canvas/Pipe |
| **Share Subscription** | Via callback's `IZoomVideoSDKShareAction` | Via callback's `IZoomVideoSDKShareAction` |
| **Depth** | 4 levels max | 5 levels max |

---

## When to Use Each Level

| Level | When | Example |
|-------|------|---------|
| **Level 1** | After SDK init, control YOUR streams | `sdk->getVideoHelper()->startVideo()` |
| **Level 2** | After session join, get session info | `sdk->getSessionInfo()->getMyself()` |
| **Level 3** | Get user objects | `session->getRemoteUsers()` |
| **Level 4** | Subscribe to video/share | `user->GetVideoCanvas()->subscribeWithView()` |
| **Level 5** | Receive raw frames | `pipe->subscribe(res, myDelegate)` |

---

## Two Rendering Paths

The SDK provides **two distinct paths** for video rendering:

### Path A: Canvas API (SDK-Rendered)

```
IZoomVideoSDKUser
    └── GetVideoCanvas()
        └── IZoomVideoSDKCanvas
            └── subscribeWithView(HWND, aspect, resolution)
                └── SDK renders directly to your window
```

**Pros**: Best quality, no CPU overhead, automatic scaling
**Use for**: Standard video conferencing UI
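
Each `subscribeWithView` should be paired with an `unSubscribeWithView` on the same window. A minimal sketch of tying that pair to a scope with RAII. `MockCanvas`, `ViewHandle`, and `ScopedCanvasView` are hypothetical; the mock drops the aspect and resolution arguments and reports success as a `bool`.

```cpp
#include <cassert>
#include <cstddef>
#include <set>

using ViewHandle = void*;  // Hypothetical stand-in for HWND

// Hypothetical stand-in for IZoomVideoSDKCanvas (simplified signatures).
class MockCanvas {
public:
    bool subscribeWithView(ViewHandle view) { return views_.insert(view).second; }
    void unSubscribeWithView(ViewHandle view) { views_.erase(view); }
    std::size_t viewCount() const { return views_.size(); }  // Demo only

private:
    std::set<ViewHandle> views_;
};

// Hypothetical guard: subscribes on construction, unsubscribes on destruction.
class ScopedCanvasView {
public:
    ScopedCanvasView(MockCanvas* canvas, ViewHandle view)
        : canvas_(canvas),
          view_(view),
          active_(canvas != nullptr && canvas->subscribeWithView(view)) {}
    ~ScopedCanvasView() {
        // Only undo a subscription that actually succeeded
        if (active_) canvas_->unSubscribeWithView(view_);
    }
    ScopedCanvasView(const ScopedCanvasView&) = delete;
    ScopedCanvasView& operator=(const ScopedCanvasView&) = delete;
    bool active() const { return active_; }

private:
    MockCanvas* canvas_;
    ViewHandle view_;
    bool active_;
};

// Usage: the view is released when the guard leaves scope.
void canvasExample() {
    MockCanvas canvas;
    int fakeWindow = 0;
    {
        ScopedCanvasView view(&canvas, &fakeWindow);
        assert(view.active());
        assert(canvas.viewCount() == 1);
    }
    assert(canvas.viewCount() == 0);
}
```

The guard holds a raw canvas pointer, so it has to be destroyed while that canvas is still valid (for example, before the user's objects go away).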

### Path B: Raw Data Pipe (Self-Rendered)

```
IZoomVideoSDKUser
    └── GetVideoPipe()
        └── IZoomVideoSDKRawDataPipe
            └── subscribe(resolution, delegate)
                └── Your IZoomVideoSDKRawDataPipeDelegate
                    └── onRawDataFrameReceived(YUVRawDataI420*)
                        └── You convert YUV→RGB and render
```

- **Pros**: Full control over frames, can process/filter/record
- **Use for**: Custom effects, AI processing, recording
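
The last hop of this path leaves YUV→RGB conversion to you. A minimal sketch of an I420 to BGRA conversion, assuming tightly packed planes and BT.601 limited-range coefficients; confirm the stride and color range of the frames you actually receive. `i420ToBgra` and `toByte` are hypothetical helpers that take the plane pointers and dimensions read from `YUVRawDataI420`.

```cpp
#include <algorithm>
#include <cassert>
#include <cstddef>
#include <cstdint>
#include <vector>

// Clamps an 8.8 fixed-point value to range, then drops the fraction bits.
inline std::uint8_t toByte(int fixedPoint) {
    return static_cast<std::uint8_t>(std::min(std::max(fixedPoint, 0), 65535) >> 8);
}

// Hypothetical helper. Assumes packed planes and BT.601 limited range.
std::vector<std::uint8_t> i420ToBgra(const std::uint8_t* y, const std::uint8_t* u,
                                     const std::uint8_t* v, int width, int height) {
    std::vector<std::uint8_t> out(static_cast<std::size_t>(width) * height * 4);
    const int chromaWidth = (width + 1) / 2;  // One U/V sample per 2x2 block
    for (int row = 0; row < height; ++row) {
        for (int col = 0; col < width; ++col) {
            const int pixel = row * width + col;
            const int chroma = (row / 2) * chromaWidth + col / 2;
            const int c = y[pixel] - 16;
            const int d = u[chroma] - 128;
            const int e = v[chroma] - 128;
            std::uint8_t* px = &out[static_cast<std::size_t>(pixel) * 4];
            px[0] = toByte(298 * c + 516 * d + 128);            // Blue
            px[1] = toByte(298 * c - 100 * d - 208 * e + 128);  // Green
            px[2] = toByte(298 * c + 409 * e + 128);            // Red
            px[3] = 255;                                        // Opaque alpha
        }
    }
    return out;
}

// Usage: a 2x2 frame with neutral chroma, black on top and white below.
void convertExample() {
    const std::uint8_t y[4] = {16, 16, 235, 235};
    const std::uint8_t u[1] = {128};
    const std::uint8_t v[1] = {128};
    const std::vector<std::uint8_t> bgra = i420ToBgra(y, u, v, 2, 2);
    assert(bgra[0] == 0 && bgra[1] == 0 && bgra[2] == 0);
    assert(bgra[8] == 255 && bgra[9] == 255 && bgra[10] == 255);
}
```

This per-pixel loop favors clarity over speed; at high resolutions a SIMD library or a GPU shader is the more usual choice.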

---

## Universal Pattern (3 Steps)

Every feature you call into follows the **same pattern**:

```cpp
// Step 1: Navigate to the helper (singleton)
IZoomVideoSDKVideoHelper* videoHelper = sdk->getVideoHelper();

// Step 2: Use it
videoHelper->startVideo();

// For subscriptions, get user first:
IZoomVideoSDKUser* user = sdk->getSessionInfo()->getMyself();
IZoomVideoSDKCanvas* canvas = user->GetVideoCanvas();
canvas->subscribeWithView(hwnd, aspect, resolution);
```

For **event-driven features**, implement `IZoomVideoSDKDelegate`:

```cpp
// Step 1: Implement delegate
class MyDelegate : public IZoomVideoSDKDelegate {
    void onUserVideoStatusChanged(...) override {
        // React to video status changes
    }
    // ... all 80+ callbacks
};

// Step 2: Register
sdk->addListener(new MyDelegate());

// Step 3: Events arrive automatically
```
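
With 80+ callbacks to implement, one common C++ technique is an adapter class that holds the empty overrides so feature classes only override what they use. A minimal sketch with a two-callback interface; `MockDelegate`, `DelegateAdapter`, `VideoWatcher`, `MockSdk`, and the simplified callback parameters are hypothetical, and it assumes the real callbacks are pure virtual.

```cpp
#include <cassert>
#include <vector>

// Hypothetical two-callback stand-in for IZoomVideoSDKDelegate.
class MockDelegate {
public:
    virtual ~MockDelegate() = default;
    virtual void onSessionJoin() = 0;
    virtual void onUserVideoStatusChanged(int userId, bool isOn) = 0;
};

// Adapter: every callback gets an empty override, written once.
class DelegateAdapter : public MockDelegate {
public:
    void onSessionJoin() override {}
    void onUserVideoStatusChanged(int, bool) override {}
};

// Feature class: overrides only the callback it cares about.
class VideoWatcher : public DelegateAdapter {
public:
    void onUserVideoStatusChanged(int userId, bool isOn) override {
        if (isOn) lastUserOn = userId;
    }
    int lastUserOn = -1;
};

// Hypothetical root that stores non-owning listener pointers and fires events.
class MockSdk {
public:
    void addListener(MockDelegate* listener) { listeners_.push_back(listener); }
    void fireVideoStatus(int userId, bool isOn) {  // Simulates an SDK event
        for (MockDelegate* listener : listeners_) {
            listener->onUserVideoStatusChanged(userId, isOn);
        }
    }

private:
    std::vector<MockDelegate*> listeners_;
};

// Usage: the watcher is declared first so it outlives the root that points to it.
void delegateExample() {
    VideoWatcher watcher;
    MockSdk sdk;
    sdk.addListener(&watcher);
    sdk.fireVideoStatus(7, true);
    assert(watcher.lastUserOn == 7);
}
```

If an SDK upgrade adds callbacks, only the adapter needs new empty overrides.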

---

## Navigation by Feature

| Feature | Navigation Path |
|---------|-----------------|
| **Start camera** | `sdk->getVideoHelper()->startVideo()` |
| **Stop camera** | `sdk->getVideoHelper()->stopVideo()` |
| **Switch camera** | `sdk->getVideoHelper()->switchCamera(deviceId)` |
| **Camera list** | `sdk->getVideoHelper()->getCameraList()` |
| **Mute audio** | `sdk->getAudioHelper()->muteAudio(user)` |
| **Unmute audio** | `sdk->getAudioHelper()->unmuteAudio(user)` |
| **Start audio** | `sdk->getAudioHelper()->startAudio()` |
| **Mic list** | `sdk->getAudioHelper()->getMicList()` |
| **Speaker list** | `sdk->getAudioHelper()->getSpeakerList()` |
| **Test mic** | `sdk->GetAudioDeviceTestHelper()->startMicTest()` |
| **Test speaker** | `sdk->GetAudioDeviceTestHelper()->startSpeakerTest()` |
| **Send chat** | `sdk->getChatHelper()->sendChatToAll(msg)` |
| **Start share** | `sdk->getShareHelper()->startShareScreen(monitorId)` |
| **Stop share** | `sdk->getShareHelper()->stopShare()` |
| **Subscribe video** | `user->GetVideoCanvas()->subscribeWithView(hwnd, ...)` |
| **Get raw frames** | `user->GetVideoPipe()->subscribe(res, delegate)` |
| **Subscribe share** | `shareAction->getShareCanvas()->subscribeWithView(hwnd, aspect)` ⚠️ From callback! |
| **Get raw share** | `shareAction->getSharePipe()->subscribe(res, delegate)` ⚠️ From callback! |
| **Kick user** | `sdk->getUserHelper()->removeUser(user)` |
| **Make host** | `sdk->getUserHelper()->makeHost(user)` |
| **Send command** | `sdk->getCmdChannel()->sendCommandToAll(cmd)` |
| **Get myself** | `sdk->getSessionInfo()->getMyself()` |
| **Get remote users** | `sdk->getSessionInfo()->getRemoteUsers()` |
| **Join subsession** | `sdk->getSubSessionHelper()->joinSubSession(id)` |
| **Start broadcast** | `sdk->getBroadcastStreamingController()->startBroadcast()` |
| **Transcription** | `sdk->getLiveTranscriptionHelper()->startLiveTranscription()` |

---

## Critical Timing Rules

### 1. Helpers Start and Stop YOUR Streams Only

```cpp
// videoHelper controls YOUR camera, not others'
sdk->getVideoHelper()->startVideo();  // Starts YOUR camera
sdk->getVideoHelper()->stopVideo();   // Stops YOUR camera

// To SEE other users' video, subscribe via their Canvas/Pipe
IZoomVideoSDKUser* remoteUser = ...;
remoteUser->GetVideoCanvas()->subscribeWithView(hwnd, ...);
```

### 2. Subscribe in onUserVideoStatusChanged, NOT onUserJoin

```cpp
// WRONG - user's video may not be ready yet
void onUserJoin(..., userList) {
    user->GetVideoCanvas()->subscribeWithView(hwnd, ...);  // Error 2!
}

// CORRECT - wait for video status change
void onUserVideoStatusChanged(..., userList) {
    for (auto user : userList) {
        if (user->GetVideoPipe()->getVideoStatus().isOn) {
            user->GetVideoCanvas()->subscribeWithView(hwnd, ...);  // Works!
        }
    }
}
```
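
A status callback can report video turning off as well as on, so it helps to track who is already subscribed. A minimal sketch; `MockUser`, its counters, and `VideoSubscriptions` are hypothetical stand-ins for the user object and its canvas calls.

```cpp
#include <cassert>
#include <set>
#include <vector>

// Hypothetical user: the counters stand in for canvas subscribe/unsubscribe calls.
struct MockUser {
    int id;
    bool videoOn;
    int subscribeCalls;
    int unsubscribeCalls;
};

// Hypothetical tracker driven from onUserVideoStatusChanged.
class VideoSubscriptions {
public:
    void onUserVideoStatusChanged(const std::vector<MockUser*>& users) {
        for (MockUser* user : users) {
            if (!user) continue;
            const bool subscribed = subscribed_.count(user->id) > 0;
            if (user->videoOn && !subscribed) {
                ++user->subscribeCalls;  // subscribeWithView would go here
                subscribed_.insert(user->id);
            } else if (!user->videoOn && subscribed) {
                ++user->unsubscribeCalls;  // unSubscribeWithView would go here
                subscribed_.erase(user->id);
            }
        }
    }

private:
    std::set<int> subscribed_;  // User IDs with an active subscription
};

// Usage: an already subscribed user is not subscribed again, and "off" unsubscribes.
void statusExample() {
    VideoSubscriptions subs;
    MockUser alice{1, true, 0, 0};
    subs.onUserVideoStatusChanged({&alice});
    subs.onUserVideoStatusChanged({&alice});
    assert(alice.subscribeCalls == 1);
    alice.videoOn = false;
    subs.onUserVideoStatusChanged({&alice});
    assert(alice.unsubscribeCalls == 1);
}
```

Real code would record the ID only when the subscribe call reports success, so a failed attempt can be retried on the next event.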

### 3. ShareAction Comes from Callback (CRITICAL!)

⚠️ **Share subscription is DIFFERENT from video subscription!**

```cpp
// WRONG - Don't use user->GetShareCanvas() for remote share!
user->GetShareCanvas()->subscribeWithView(hwnd, ...);  // Won't work!

// CORRECT - Use IZoomVideoSDKShareAction from the callback
void onUserShareStatusChanged(IZoomVideoSDKShareHelper* pShareHelper,
                               IZoomVideoSDKUser* pUser,
                               IZoomVideoSDKShareAction* pShareAction) {
    if (!pShareAction) return;
    
    ZoomVideoSDKShareStatus status = pShareAction->getShareStatus();
    
    if (status == ZoomVideoSDKShareStatus_Start || 
        status == ZoomVideoSDKShareStatus_Resume) {
        // Canvas API (SDK-rendered)
        IZoomVideoSDKCanvas* shareCanvas = pShareAction->getShareCanvas();
        if (shareCanvas) {
            shareCanvas->subscribeWithView(shareHwnd, ZoomVideoSDKVideoAspect_Original);
        }
        
        // OR Raw Data Pipe (self-rendered)
        // IZoomVideoSDKRawDataPipe* sharePipe = pShareAction->getSharePipe();
        // if (sharePipe) sharePipe->subscribe(ZoomVideoSDKResolution_720P, myDelegate);
    }
    else if (status == ZoomVideoSDKShareStatus_Stop) {
        // Unsubscribe when share stops
        IZoomVideoSDKCanvas* shareCanvas = pShareAction->getShareCanvas();
        if (shareCanvas) {
            shareCanvas->unSubscribeWithView(shareHwnd);
        }
    }
}
```

**Why?** The `IZoomVideoSDKShareAction` represents a specific share stream and is only valid within the callback context. You cannot navigate to it via user objects.

### 4. Check nullptr Before Use

```cpp
IZoomVideoSDKCanvas* canvas = user->GetVideoCanvas();
if (canvas) {
    canvas->subscribeWithView(hwnd, aspect, resolution);
}
```
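
The same check applies at every hop of a longer path. A minimal sketch that walks root → session → user → canvas and reports which hop was missing; the `Mock*` types, `NavResult`, and `findSelfCanvas` are hypothetical, and the sketch assumes any hop can return `nullptr`.

```cpp
#include <cassert>

// Hypothetical stand-ins that mirror the navigation method names.
struct MockCanvas {};
struct MockUser {
    MockCanvas* canvas = nullptr;
    MockCanvas* GetVideoCanvas() { return canvas; }
};
struct MockSession {
    MockUser* myself = nullptr;
    MockUser* getMyself() { return myself; }
};
struct MockSdk {
    MockSession* session = nullptr;
    MockSession* getSessionInfo() { return session; }
};

// Hypothetical result naming the first missing hop.
enum class NavResult { Ok, NoSdk, NoSession, NoUser, NoCanvas };

// Sets out to the canvas on success and to nullptr on any failure.
NavResult findSelfCanvas(MockSdk* sdk, MockCanvas*& out) {
    out = nullptr;
    if (!sdk) return NavResult::NoSdk;
    MockSession* session = sdk->getSessionInfo();
    if (!session) return NavResult::NoSession;
    MockUser* myself = session->getMyself();
    if (!myself) return NavResult::NoUser;
    out = myself->GetVideoCanvas();
    return out ? NavResult::Ok : NavResult::NoCanvas;
}

// Usage: before a session exists, the walk stops at the session hop.
void navigationExample() {
    MockSdk sdk;
    MockCanvas* canvas = nullptr;
    assert(findSelfCanvas(&sdk, canvas) == NavResult::NoSession);
    assert(canvas == nullptr);
}
```

Naming the failed hop makes timing mistakes easier to spot in logs than a crash inside a chained `a->b()->c()` call.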

---

## Practical Rules

### 1. Get Helpers After Initialize

```cpp
// WRONG - SDK not initialized
IZoomVideoSDKVideoHelper* helper = sdk->getVideoHelper();  // nullptr!
sdk->initialize(params);

// CORRECT
sdk->initialize(params);
IZoomVideoSDKVideoHelper* helper = sdk->getVideoHelper();  // Valid
```

### 2. Get Session/Users After Join

```cpp
// WRONG - not in session yet
IZoomVideoSDKSession* session = sdk->getSessionInfo();  // nullptr!
sdk->joinSession(context);

// CORRECT - wait for onSessionJoin callback
void onSessionJoin() {
    IZoomVideoSDKSession* session = sdk->getSessionInfo();  // Valid
    IZoomVideoSDKUser* myself = session->getMyself();       // Valid
}
```
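
UI code may ask for session work before the join completes. A minimal sketch that queues such work until `onSessionJoin` fires; `JoinGate` and `runWhenJoined` are hypothetical, the `onSessionLeave` hook is an assumption, and all calls are assumed to happen on one thread.

```cpp
#include <cassert>
#include <functional>
#include <utility>
#include <vector>

// Hypothetical gate for work that needs a joined session. Not thread-safe.
class JoinGate {
public:
    // Runs the task now if joined, otherwise queues it.
    void runWhenJoined(std::function<void()> task) {
        if (joined_) {
            task();
        } else {
            pending_.push_back(std::move(task));
        }
    }

    // Forward the delegate's onSessionJoin callback here.
    void onSessionJoin() {
        joined_ = true;
        std::vector<std::function<void()>> tasks;
        tasks.swap(pending_);  // Empty the queue before running anything
        for (auto& task : tasks) task();
    }

    // Assumed leave callback: later tasks are queued again.
    void onSessionLeave() { joined_ = false; }

private:
    bool joined_ = false;
    std::vector<std::function<void()>> pending_;
};

// Usage: the first task waits for the join, the second runs immediately.
void gateExample() {
    JoinGate gate;
    int ran = 0;
    gate.runWhenJoined([&] { ++ran; });
    assert(ran == 0);
    gate.onSessionJoin();
    assert(ran == 1);
    gate.runWhenJoined([&] { ++ran; });
    assert(ran == 2);
}
```

Queued tasks should call `getSessionInfo()` inside the lambda rather than capture a session pointer fetched earlier.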

### 3. One HWND Per Video Stream

```cpp
// Each subscribed stream needs its own window
HWND selfWindow = CreateWindow(...);
HWND user1Window = CreateWindow(...);
HWND user2Window = CreateWindow(...);

myself->GetVideoCanvas()->subscribeWithView(selfWindow, ...);
user1->GetVideoCanvas()->subscribeWithView(user1Window, ...);
user2->GetVideoCanvas()->subscribeWithView(user2Window, ...);
```
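
Participants come and go, so windows are usually created on demand. A minimal sketch of a registry that keeps exactly one window per stream, assuming a user's camera and share count as separate streams; `WindowRegistry`, `StreamKind`, and the integer `WindowId` (standing in for `HWND`) are hypothetical.

```cpp
#include <cassert>
#include <functional>
#include <map>
#include <utility>

using WindowId = int;  // Hypothetical stand-in for HWND
enum class StreamKind { Video, Share };

// Hypothetical registry: one window per (user ID, stream kind) pair.
class WindowRegistry {
public:
    WindowRegistry(std::function<WindowId()> create,
                   std::function<void(WindowId)> destroy)
        : create_(std::move(create)), destroy_(std::move(destroy)) {}

    // Returns the stream's window, creating it on first use.
    WindowId acquire(int userId, StreamKind kind) {
        const Key key(userId, kind);
        auto it = windows_.find(key);
        if (it == windows_.end()) {
            it = windows_.emplace(key, create_()).first;
        }
        return it->second;
    }

    // Destroys the stream's window; returns false if none was registered.
    bool release(int userId, StreamKind kind) {
        auto it = windows_.find(Key(userId, kind));
        if (it == windows_.end()) return false;
        destroy_(it->second);
        windows_.erase(it);
        return true;
    }

private:
    using Key = std::pair<int, StreamKind>;
    std::function<WindowId()> create_;       // Would wrap CreateWindow
    std::function<void(WindowId)> destroy_;  // Would wrap DestroyWindow
    std::map<Key, WindowId> windows_;
};

// Usage: same stream reuses its window, different streams never share one.
void registryExample() {
    WindowId next = 0;
    WindowRegistry registry([&] { return ++next; }, [](WindowId) {});
    const WindowId video = registry.acquire(1, StreamKind::Video);
    assert(registry.acquire(1, StreamKind::Video) == video);
    assert(registry.acquire(1, StreamKind::Share) != video);
    assert(registry.acquire(2, StreamKind::Video) != video);
}
```

Call `unSubscribeWithView` before `release` so the canvas is no longer targeting a window that is being destroyed.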

---

## Deepest Paths (Maximum Depth = 5)

| Path | Use Case |
|------|----------|
| `IZoomVideoSDK` → `getVideoHelper()` → `getCameraList()` → `IZoomVideoSDKCameraDevice` → `getDeviceId()` | Enumerate cameras |
| `IZoomVideoSDK` → `getSessionInfo()` → `getMyself()` → `GetVideoPipe()` → `subscribe(resolution, delegate)` | Raw self video |
| `IZoomVideoSDK` → `getSessionInfo()` → `getRemoteUsers()` → `user->GetVideoCanvas()` → `subscribeWithView()` | Remote video display |
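
The camera path from the table can be sketched end to end as a lookup for the selected device's ID. The `Mock*` types and `selectedCameraId` are hypothetical; the sketch assumes the list offers `GetCount()` / `GetItem(i)` and that device IDs are wide strings on Windows.

```cpp
#include <cassert>
#include <string>
#include <vector>

// Hypothetical stand-in for IZoomVideoSDKCameraDevice (wide IDs assumed).
struct MockCamera {
    std::wstring id;
    bool selected;
    const wchar_t* getDeviceId() { return id.c_str(); }
    bool isSelectedDevice() { return selected; }
};

// Hypothetical list with assumed index-based accessors.
struct MockCameraList {
    std::vector<MockCamera*> items;
    int GetCount() { return static_cast<int>(items.size()); }
    MockCamera* GetItem(int index) { return items[index]; }
};

// Hypothetical helper and root objects.
struct MockVideoHelper {
    MockCameraList* cameras;
    MockCameraList* getCameraList() { return cameras; }
};
struct MockSdk {
    MockVideoHelper* video;
    MockVideoHelper* getVideoHelper() { return video; }
};

// Walks root -> helper -> list -> device -> ID; returns empty if nothing matches.
std::wstring selectedCameraId(MockSdk* sdk) {
    MockVideoHelper* helper = sdk ? sdk->getVideoHelper() : nullptr;
    MockCameraList* list = helper ? helper->getCameraList() : nullptr;
    if (!list) return std::wstring();
    for (int i = 0; i < list->GetCount(); ++i) {
        MockCamera* camera = list->GetItem(i);
        if (camera && camera->isSelectedDevice()) {
            const wchar_t* id = camera->getDeviceId();
            return id ? std::wstring(id) : std::wstring();  // Copy the string out
        }
    }
    return std::wstring();
}

// Usage: the second camera is the selected one.
void cameraExample() {
    MockCamera builtIn{L"cam-0", false};
    MockCamera usb{L"cam-1", true};
    MockCameraList list;
    list.items = {&builtIn, &usb};
    MockVideoHelper helper{&list};
    MockSdk sdk{&helper};
    assert(selectedCameraId(&sdk) == L"cam-1");
}
```

Copying the ID into a `std::wstring` avoids holding a pointer into a device object you don't own; the copy can later be passed to `switchCamera(deviceId)`.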

---

## Related Documentation

- [API Reference](../references/windows-reference.md) - Complete method signatures
- [SKILL.md](../SKILL.md) - Main skill overview with code examples
- [Video Rendering Guide](../SKILL.md#video-rendering---two-approaches) - Canvas vs Raw Data comparison

---

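**TL;DR**: Start at `IZoomVideoSDK`, navigate to helpers for YOUR streams, and navigate to users for THEIR streams. Subscribe to video in `onUserVideoStatusChanged`, not `onUserJoin`. Subscribe to shares through the `IZoomVideoSDKShareAction` passed to `onUserShareStatusChanged`.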
