# Cloud Recording

Example code for starting, pausing, resuming, and stopping cloud recording in a session, and for handling recording consent.

**Official Sample**: `VSDK_CloudRecording` in [videosdk-windows-rawdata-sample](https://github.com/zoom/videosdk-windows-rawdata-sample)

---

## Overview

Cloud recording saves session recordings to Zoom's cloud storage. The SDK lets you:
- Start, pause, resume, and stop recording programmatically
- Handle recording consent
- Receive recording status notifications

```
┌─────────────────────────────────────────────────────────────────┐
│                    CLOUD RECORDING FLOW                         │
├─────────────────────────────────────────────────────────────────┤
│  1. Check canStartRecording()                                   │
│  2. Start recording → startCloudRecording()                     │
│  3. Handle consent → onCloudRecordingStatus() callback          │
│  4. Stop recording → stopCloudRecording()                       │
└─────────────────────────────────────────────────────────────────┘
```
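
The four steps in the diagram can be traced end to end without the SDK. This is a minimal sketch, assuming hypothetical stand-ins: `FakeRecordingHelper`, `FakeConsentHandler`, `FakeError_CannotRecord`, and `RunRecordingFlow` are not SDK names, and the enum values are placeholders. The fake also fires the status callback synchronously, which is a simplification you should not rely on with the real delegate.

```cpp
#include <cassert>
#include <functional>
#include <string>
#include <vector>

// Hypothetical stand-ins for the SDK enums (numeric values are assumptions)
enum ZoomVideoSDKErrors { ZoomVideoSDKErrors_Success, FakeError_CannotRecord };
enum RecordingStatus { RecordingStatus_Start, RecordingStatus_Stop };

// Hypothetical stand-in for IZoomVideoSDKRecordingConsentHandler
struct FakeConsentHandler {
    bool accepted = false;
    void accept() { accepted = true; }
};

// Hypothetical stand-in for IZoomVideoSDKRecordingHelper
struct FakeRecordingHelper {
    bool allowed = true;
    FakeConsentHandler consent;
    std::function<void(RecordingStatus, FakeConsentHandler*)> onCloudRecordingStatus;

    ZoomVideoSDKErrors canStartRecording() {
        return allowed ? ZoomVideoSDKErrors_Success : FakeError_CannotRecord;
    }
    ZoomVideoSDKErrors startCloudRecording() {
        assert(onCloudRecordingStatus);
        // Assumption: consent is requested together with the Start status
        onCloudRecordingStatus(RecordingStatus_Start, &consent);
        return ZoomVideoSDKErrors_Success;
    }
    ZoomVideoSDKErrors stopCloudRecording() {
        assert(onCloudRecordingStatus);
        onCloudRecordingStatus(RecordingStatus_Stop, nullptr);
        return ZoomVideoSDKErrors_Success;
    }
};

// Hypothetical driver: runs steps 1-4 and appends each event to `log`
bool RunRecordingFlow(FakeRecordingHelper& helper, std::vector<std::string>& log) {
    // Step 3 happens inside the callback, so register it before starting
    helper.onCloudRecordingStatus = [&log](RecordingStatus status,
                                           FakeConsentHandler* handler) {
        log.push_back(status == RecordingStatus_Start ? "started" : "stopped");
        if (handler) {
            handler->accept();
            log.push_back("consent accepted");
        }
    };

    if (helper.canStartRecording() != ZoomVideoSDKErrors_Success) return false;    // Step 1
    if (helper.startCloudRecording() != ZoomVideoSDKErrors_Success) return false;  // Step 2
    return helper.stopCloudRecording() == ZoomVideoSDKErrors_Success;              // Step 4
}
```

If step 1 fails, nothing is started and the callback never runs.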

---

## Prerequisites

- The session must have cloud recording enabled
- The user must have recording privileges (host, or granted permission)
- The Zoom account must be valid and have cloud recording quota available

---

## Complete Working Code

### RecordingManager.h

```cpp
#pragma once
#include <windows.h>
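#include "zoom_video_sdk_interface.h"
// Assumed header path for the recording helper; check your SDK's include folder
#include "helpers/zoom_video_sdk_recording_helper_interface.h"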

USING_ZOOM_VIDEO_SDK_NAMESPACE

class RecordingManager {
public:
    explicit RecordingManager(IZoomVideoSDK* sdk);
    
    // Recording control: each returns true if the SDK call succeeded
    bool StartRecording();
    bool StopRecording();
    bool PauseRecording();
    bool ResumeRecording();
    
    // Status
    bool CanStartRecording();
    // Set on Start, cleared on Stop or DiskFull; pausing leaves it unchanged
    bool IsRecording() const { return m_isRecording; }
    
    // Called from the delegate's onCloudRecordingStatus()
    void OnRecordingStatus(RecordingStatus status,
                           IZoomVideoSDKRecordingConsentHandler* handler);
    
private:
    IZoomVideoSDK* m_sdk;
    IZoomVideoSDKRecordingHelper* m_recordingHelper;
    bool m_isRecording;
};
```

### RecordingManager.cpp

```cpp
#include "RecordingManager.h"
#include <iostream>

RecordingManager::RecordingManager(IZoomVideoSDK* sdk)
    : m_sdk(sdk)
    , m_recordingHelper(nullptr)
    , m_isRecording(false) {
}

bool RecordingManager::CanStartRecording() {
    m_recordingHelper = m_sdk->getRecordingHelper();
    if (!m_recordingHelper) {
        std::cout << "Recording helper not available" << std::endl;
        return false;
    }
    
    ZoomVideoSDKErrors err = m_recordingHelper->canStartRecording();
    if (err == ZoomVideoSDKErrors_Success) {
        return true;
    }
    
    std::cout << "Cannot start recording: " << err << std::endl;
    return false;
}

bool RecordingManager::StartRecording() {
    if (!CanStartRecording()) {
        return false;
    }
    
    ZoomVideoSDKErrors err = m_recordingHelper->startCloudRecording();
    if (err == ZoomVideoSDKErrors_Success) {
        std::cout << "Cloud recording started" << std::endl;
        return true;
    }
    
    std::cout << "Start recording failed: " << err << std::endl;
    return false;
}

bool RecordingManager::StopRecording() {
    if (!m_recordingHelper) {
        m_recordingHelper = m_sdk->getRecordingHelper();
    }
    
    if (!m_recordingHelper) {
        return false;
    }
    
    ZoomVideoSDKErrors err = m_recordingHelper->stopCloudRecording();
    if (err == ZoomVideoSDKErrors_Success) {
        std::cout << "Cloud recording stopped" << std::endl;
        m_isRecording = false;
        return true;
    }
    
    std::cout << "Stop recording failed: " << err << std::endl;
    return false;
}

bool RecordingManager::PauseRecording() {
    if (!m_recordingHelper) return false;
    
    ZoomVideoSDKErrors err = m_recordingHelper->pauseCloudRecording();
    if (err == ZoomVideoSDKErrors_Success) {
        std::cout << "Recording paused" << std::endl;
        return true;
    }
    return false;
}

bool RecordingManager::ResumeRecording() {
    if (!m_recordingHelper) return false;
    
    ZoomVideoSDKErrors err = m_recordingHelper->resumeCloudRecording();
    if (err == ZoomVideoSDKErrors_Success) {
        std::cout << "Recording resumed" << std::endl;
        return true;
    }
    return false;
}

void RecordingManager::OnRecordingStatus(RecordingStatus status,
                                          IZoomVideoSDKRecordingConsentHandler* handler) {
    switch (status) {
        case RecordingStatus_Start:
            std::cout << "Recording started" << std::endl;
            m_isRecording = true;
            break;
            
        case RecordingStatus_Stop:
            std::cout << "Recording stopped" << std::endl;
            m_isRecording = false;
            break;
            
        case RecordingStatus_Pause:
            std::cout << "Recording paused" << std::endl;
            break;
            
        case RecordingStatus_Connecting:
            std::cout << "Recording connecting..." << std::endl;
            break;
            
        case RecordingStatus_DiskFull:
            std::cout << "Recording stopped - disk full!" << std::endl;
            m_isRecording = false;
            break;
            
        default:
            std::cout << "Recording status: " << status << std::endl;
            break;
    }
    
    // handler is null when consent is not required
    if (handler) {
        // Sample only: accepts on the user's behalf.
        // In production, prompt the user and call accept() or decline().
        handler->accept();
        std::cout << "Recording consent accepted" << std::endl;
    }
}
```

### Using in Delegate

```cpp
class MyDelegate : public IZoomVideoSDKDelegate {
private:
    RecordingManager* m_recordingManager;
    
public:
    MyDelegate(IZoomVideoSDK* sdk) {
        m_recordingManager = new RecordingManager(sdk);
    }
    
    void onSessionJoin() override {
        // Start recording when session begins
        if (m_recordingManager->CanStartRecording()) {
            m_recordingManager->StartRecording();
        }
    }
    
    void onSessionLeave() override {
        // Stop recording before leaving
        if (m_recordingManager->IsRecording()) {
            m_recordingManager->StopRecording();
        }
    }
    
    void onCloudRecordingStatus(RecordingStatus status,
                                IZoomVideoSDKRecordingConsentHandler* handler) override {
        m_recordingManager->OnRecordingStatus(status, handler);
    }
    
    void onUserRecordingConsent(IZoomVideoSDKUser* user) override {
        std::wcout << L"User gave recording consent: " 
                   << user->getUserName() << std::endl;
    }
    
    // ... other callbacks
};
```

---

## Recording Status Values

| Status | Description |
|--------|-------------|
| `RecordingStatus_Start` | Recording has started |
| `RecordingStatus_Stop` | Recording has stopped |
| `RecordingStatus_Pause` | Recording is paused |
| `RecordingStatus_Connecting` | Connecting to the recording service |
| `RecordingStatus_DiskFull` | Recording stopped because storage is full |
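
One way to use these values is to drive which recording buttons a UI enables. This is a minimal sketch under stated assumptions: the enum is a local stand-in for the SDK's, `RecordingControls` and `ControlsFor` are hypothetical, and disabling everything during `Connecting` and `DiskFull` is a design choice, not an SDK rule.

```cpp
#include <cassert>

// Stand-in for the SDK enum (order and numeric values are assumptions)
enum RecordingStatus {
    RecordingStatus_Start,
    RecordingStatus_Stop,
    RecordingStatus_Pause,
    RecordingStatus_Connecting,
    RecordingStatus_DiskFull
};

// Hypothetical: which buttons the UI should enable
struct RecordingControls {
    bool canStart;
    bool canPause;
    bool canResume;
    bool canStop;
};

// Hypothetical mapping from the latest status to enabled buttons
RecordingControls ControlsFor(RecordingStatus status) {
    switch (status) {
        case RecordingStatus_Start: return {false, true, false, true};
        case RecordingStatus_Pause: return {false, false, true, true};
        case RecordingStatus_Stop:  return {true, false, false, false};
        default:
            // Assumption: wait while connecting, and block while storage is full
            return {false, false, false, false};
    }
}

// Usage: a paused recording offers Resume and Stop
void ExampleControls() {
    RecordingControls controls = ControlsFor(RecordingStatus_Pause);
    assert(controls.canResume && controls.canStop);
}
```

The `default` branch also disables every button for any status not listed in the table. `canStart` only reflects the status, so still check `canStartRecording()` before starting.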

---

## Recording Consent

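When recording starts, participants may need to consent. In that case `onCloudRecordingStatus` receives a non-null handler, and you respond with either `accept()` or `decline()`: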

```cpp
void onCloudRecordingStatus(RecordingStatus status,
                            IZoomVideoSDKRecordingConsentHandler* handler) override {
    if (handler) {
        // Options:
        handler->accept();   // Accept recording
        handler->decline();  // Decline (will leave session)
    }
}
```

---

## IZoomVideoSDKRecordingHelper Methods

| Method | Returns | Description |
|--------|---------|-------------|
| `canStartRecording()` | `ZoomVideoSDKErrors` | Check whether recording can start (`ZoomVideoSDKErrors_Success` if so) |
| `startCloudRecording()` | `ZoomVideoSDKErrors` | Start recording |
| `stopCloudRecording()` | `ZoomVideoSDKErrors` | Stop recording |
| `pauseCloudRecording()` | `ZoomVideoSDKErrors` | Pause recording |
| `resumeCloudRecording()` | `ZoomVideoSDKErrors` | Resume recording |
| `getCloudRecordingStatus()` | `RecordingStatus` | Get current status |
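
`getCloudRecordingStatus()` lets a single button toggle between pause and resume without keeping a separate flag. This is a minimal sketch: `FakeRecordingHelper` and `TogglePause` are hypothetical, the enums are local stand-ins, and the fake only counts the calls it receives.

```cpp
#include <cassert>

// Stand-ins for the SDK enums
enum ZoomVideoSDKErrors { ZoomVideoSDKErrors_Success };
enum RecordingStatus { RecordingStatus_Start, RecordingStatus_Stop, RecordingStatus_Pause };

// Hypothetical stand-in for IZoomVideoSDKRecordingHelper
struct FakeRecordingHelper {
    RecordingStatus status = RecordingStatus_Stop;
    int pauseCalls = 0;
    int resumeCalls = 0;

    RecordingStatus getCloudRecordingStatus() { return status; }
    ZoomVideoSDKErrors pauseCloudRecording() {
        ++pauseCalls;
        return ZoomVideoSDKErrors_Success;
    }
    ZoomVideoSDKErrors resumeCloudRecording() {
        ++resumeCalls;
        return ZoomVideoSDKErrors_Success;
    }
};

// Hypothetical helper: pauses if recording, resumes if paused, else does nothing
bool TogglePause(FakeRecordingHelper& helper) {
    switch (helper.getCloudRecordingStatus()) {
        case RecordingStatus_Start:
            return helper.pauseCloudRecording() == ZoomVideoSDKErrors_Success;
        case RecordingStatus_Pause:
            return helper.resumeCloudRecording() == ZoomVideoSDKErrors_Success;
        default:
            return false;  // No active recording to toggle
    }
}

// Usage: toggling an active recording pauses it
void ExampleToggle() {
    FakeRecordingHelper helper;
    helper.status = RecordingStatus_Start;
    TogglePause(helper);
    assert(helper.pauseCalls == 1);
}
```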

---

## Common Issues

### canStartRecording() Returns Error

**Causes**:
- The user is not the host and has no recording permission
- Cloud recording is not enabled for the account
- A recording is already in progress

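**Fix**: Confirm with `getCloudRecordingStatus()` that no recording is in progress, then check the user's permissions and the account's cloud recording settings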
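
The "already recording" cause can be separated from the other two by reading the status first. This is a minimal sketch: `StartCheck`, `DiagnoseStart`, `FakeRecordingHelper`, and `FakeError_CannotRecord` are hypothetical.

```cpp
#include <cassert>

// Stand-ins for the SDK enums
enum ZoomVideoSDKErrors { ZoomVideoSDKErrors_Success, FakeError_CannotRecord };
enum RecordingStatus {
    RecordingStatus_Start,
    RecordingStatus_Stop
};

// Hypothetical stand-in for IZoomVideoSDKRecordingHelper
struct FakeRecordingHelper {
    RecordingStatus status = RecordingStatus_Stop;
    bool permitted = true;  // Covers both user permission and account settings

    RecordingStatus getCloudRecordingStatus() { return status; }
    ZoomVideoSDKErrors canStartRecording() {
        bool ok = permitted && status == RecordingStatus_Stop;
        return ok ? ZoomVideoSDKErrors_Success : FakeError_CannotRecord;
    }
};

// Hypothetical result type for the diagnosis
enum class StartCheck { Ready, AlreadyRecording, CheckPermissionsOrAccount };

StartCheck DiagnoseStart(FakeRecordingHelper& helper) {
    // RecordingStatus_Start means a recording has started
    RecordingStatus status = helper.getCloudRecordingStatus();
    if (status == RecordingStatus_Start) {
        return StartCheck::AlreadyRecording;
    }
    // Any remaining failure points at permissions or account settings
    return helper.canStartRecording() == ZoomVideoSDKErrors_Success
               ? StartCheck::Ready
               : StartCheck::CheckPermissionsOrAccount;
}

// Usage: a started recording counts as already recording
void ExampleDiagnose() {
    FakeRecordingHelper helper;
    helper.status = RecordingStatus_Start;
    assert(DiagnoseStart(helper) == StartCheck::AlreadyRecording);
}
```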

### Recording Doesn't Start

**Cause**: Recording was requested before the session was fully joined

**Fix**: Wait for `onSessionJoin` before starting:
```cpp
void onSessionJoin() override {
    // Safe to start recording now
    recordingManager->StartRecording();
}
```
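
If the user can press Record before the join completes, the request can be queued and replayed from `onSessionJoin`. This is a minimal sketch: `DeferredStart` is a hypothetical helper, and the callable it wraps stands in for `StartRecording()`.

```cpp
#include <cassert>
#include <functional>
#include <utility>

// Hypothetical helper: holds a start request until the session is joined.
// Not synchronized: call all methods from the same thread.
class DeferredStart {
public:
    explicit DeferredStart(std::function<void()> start) : m_start(std::move(start)) {
        assert(m_start);
    }

    // Call when the user presses Record
    void Request() {
        if (m_joined) {
            m_start();
        } else {
            m_pending = true;  // Repeated early requests collapse into one
        }
    }

    // Call from onSessionJoin
    void OnSessionJoin() {
        m_joined = true;
        if (std::exchange(m_pending, false)) {
            m_start();
        }
    }

    // Call from onSessionLeave; drops any request that never ran
    void OnSessionLeave() {
        m_joined = false;
        m_pending = false;
    }

private:
    std::function<void()> m_start;
    bool m_joined = false;
    bool m_pending = false;
};
```

In a delegate that owns `m_recordingManager`, it could be constructed with `[this] { m_recordingManager->StartRecording(); }`.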

### Consent Handler is NULL

**Cause**: Consent is not required for this session

**Fix**: This is normal, since not all sessions require consent. Check `handler` for null before calling `accept()` or `decline()`

---

## Related Documentation

- [Session Join Pattern](session-join-pattern.md) - Session setup
- [Delegate Methods](../references/delegate-methods.md) - Recording callbacks
- [API Reference](../references/windows-reference.md) - Method signatures
