# Command Channel

Complete working code for custom command messaging between participants.

**Official Sample**: `VSDK_CommandChannel` in [videosdk-windows-rawdata-sample](https://github.com/zoom/videosdk-windows-rawdata-sample)

---

## Overview

The command channel enables custom data exchange between participants. Use cases:
- Application-specific signaling
- Game state synchronization
- Custom control messages
- Real-time collaboration data

```
┌─────────────────────────────────────────────────────────────────┐
│                    COMMAND CHANNEL FLOW                         │
├─────────────────────────────────────────────────────────────────┤
│  Sender:                                                        │
│    getCmdChannel() → sendCommand() or sendCommandToAll()        │
│                                                                 │
│  Receiver:                                                      │
│    onCommandReceived(sender, command) callback                  │
└─────────────────────────────────────────────────────────────────┘
```
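
The flow above can be modeled in memory, which may help when exercising message handlers without a live session. This is a minimal sketch: `FakeUser` and `FakeCmdChannel` are hypothetical stand-ins, not SDK types.

```cpp
#include <functional>
#include <map>
#include <string>
#include <utility>

// Hypothetical stand-in for IZoomVideoSDKUser.
struct FakeUser {
    std::wstring name;
};

// Hypothetical in-memory model of the send/receive flow.
class FakeCmdChannel {
public:
    using Receiver = std::function<void(const FakeUser*, const std::wstring&)>;

    // Registers the callback that plays the role of onCommandReceived.
    void Join(const FakeUser* user, Receiver onCommand) {
        m_receivers[user] = std::move(onCommand);
    }

    // A nullptr target broadcasts; otherwise only the target receives cmd.
    // Returns the number of participants the command was delivered to.
    int Send(const FakeUser* sender, const FakeUser* target,
             const std::wstring& cmd) const {
        int delivered = 0;
        for (const auto& entry : m_receivers) {
            const bool broadcastHit = (target == nullptr);
            if (broadcastHit || entry.first == target) {
                entry.second(sender, cmd);
                ++delivered;
            }
        }
        return delivered;
    }

private:
    std::map<const FakeUser*, Receiver> m_receivers;
};
```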

---

## Limitations

| Limit | Value |
|-------|-------|
| Max message rate | 60 messages/second |
| Max message size | ~1KB recommended |
| Reliability | Best effort (not guaranteed) |
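
Because delivery is best effort, a receiver may want to notice lost or repeated commands. One possible approach, sketched here, assumes the application adds its own per-sender sequence number to each command; `SequenceTracker` and the sender ID string are hypothetical, not SDK features.

```cpp
#include <cstdint>
#include <map>
#include <string>

enum class SeqResult { InOrder, Gap, Stale };

// Hypothetical helper. Assumption: each sender numbers its commands
// consecutively and includes that number in the payload.
class SequenceTracker {
public:
    SeqResult Observe(const std::wstring& senderId, std::uint64_t seq) {
        auto it = m_last.find(senderId);
        if (it == m_last.end()) {
            // First command seen from this sender becomes the baseline.
            m_last[senderId] = seq;
            return SeqResult::InOrder;
        }
        if (seq <= it->second) {
            return SeqResult::Stale;  // Duplicate or late arrival
        }
        const bool contiguous = (seq == it->second + 1);
        it->second = seq;
        return contiguous ? SeqResult::InOrder : SeqResult::Gap;
    }

private:
    std::map<std::wstring, std::uint64_t> m_last;  // Highest seq per sender
};
```

On `Gap` the receiver could ask the sender to resend its current state; on `Stale` it can usually drop the command.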

**Note**: Commands are not persisted, so late joiners do not receive commands sent before they joined.
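
If late joiners need the current state, the application has to replay it. A minimal sketch, assuming a hypothetical text protocol in which `set:key=value` updates a value and `sync` requests a snapshot (neither the protocol nor `SharedState` is part of the SDK):

```cpp
#include <map>
#include <string>
#include <vector>

// Hypothetical key/value state mirrored across participants.
class SharedState {
public:
    // Applies an incoming command and returns any replies for the sender.
    // Assumed protocol: "set:key=value" updates, "sync" requests a snapshot.
    std::vector<std::wstring> Handle(const std::wstring& cmd) {
        if (cmd == L"sync") {
            return Snapshot();
        }
        const std::wstring prefix = L"set:";
        if (cmd.compare(0, prefix.size(), prefix) == 0) {
            const auto eq = cmd.find(L'=', prefix.size());
            if (eq != std::wstring::npos) {
                m_values[cmd.substr(prefix.size(), eq - prefix.size())] =
                    cmd.substr(eq + 1);
            }
        }
        return {};
    }

    // Encodes the current state as one "set:" command per key.
    std::vector<std::wstring> Snapshot() const {
        std::vector<std::wstring> commands;
        for (const auto& kv : m_values) {
            commands.push_back(L"set:" + kv.first + L"=" + kv.second);
        }
        return commands;
    }

private:
    std::map<std::wstring, std::wstring> m_values;
};
```

Snapshot replies count against the rate limit, so it is probably best for a single designated participant to answer `sync` and to send the replies only to the requester.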

---

## Complete Working Code

### CommandHandler.h

```cpp
#pragma once
#include <windows.h>
#include <string>
#include <functional>
#include "zoom_video_sdk_interface.h"

USING_ZOOM_VIDEO_SDK_NAMESPACE

class CommandHandler {
public:
    CommandHandler(IZoomVideoSDK* sdk);
    
    // Send commands
    bool SendToAll(const std::wstring& command);
    bool SendToUser(IZoomVideoSDKUser* user, const std::wstring& command);
    
    // Connection status
    bool IsConnected() const { return m_connected; }
    
    // Callbacks from delegate
    void OnCommandReceived(IZoomVideoSDKUser* sender, const zchar_t* command);
    void OnConnectResult(bool success);
    
    // Set message handler
    using MessageCallback = std::function<void(IZoomVideoSDKUser*, const std::wstring&)>;
    void SetMessageHandler(MessageCallback callback) { m_callback = callback; }
    
private:
    IZoomVideoSDK* m_sdk;
    IZoomVideoSDKCmdChannel* m_cmdChannel;
    bool m_connected;
    MessageCallback m_callback;
};
```

### CommandHandler.cpp

```cpp
#include "CommandHandler.h"
#include <iostream>

CommandHandler::CommandHandler(IZoomVideoSDK* sdk)
    : m_sdk(sdk)
    , m_cmdChannel(nullptr)
    , m_connected(false) {
}

bool CommandHandler::SendToAll(const std::wstring& command) {
    if (!m_cmdChannel) {
        m_cmdChannel = m_sdk->getCmdChannel();
    }
    
    if (!m_cmdChannel) {
        std::cout << "Command channel not available" << std::endl;
        return false;
    }
    
    // A null receiver broadcasts the command to all participants
    ZoomVideoSDKErrors err = m_cmdChannel->sendCommand(nullptr, command.c_str());
    if (err == ZoomVideoSDKErrors_Success) {
        std::wcout << L"Sent to all: " << command << std::endl;
        return true;
    }
    
    std::cout << "Send failed: " << err << std::endl;
    return false;
}

bool CommandHandler::SendToUser(IZoomVideoSDKUser* user, const std::wstring& command) {
    if (!user) return false;
    
    if (!m_cmdChannel) {
        m_cmdChannel = m_sdk->getCmdChannel();
    }
    
    if (!m_cmdChannel) {
        return false;
    }
    
    ZoomVideoSDKErrors err = m_cmdChannel->sendCommand(user, command.c_str());
    if (err == ZoomVideoSDKErrors_Success) {
        std::wcout << L"Sent to " << user->getUserName() 
                   << L": " << command << std::endl;
        return true;
    }
    
    std::cout << "Send failed: " << err << std::endl;
    return false;
}

void CommandHandler::OnCommandReceived(IZoomVideoSDKUser* sender, const zchar_t* command) {
    if (!sender || !command) return;
    
    std::wstring cmdStr(command);
    std::wcout << L"Command from " << sender->getUserName() 
               << L": " << cmdStr << std::endl;
    
    // Call user handler if set
    if (m_callback) {
        m_callback(sender, cmdStr);
    }
}

void CommandHandler::OnConnectResult(bool success) {
    m_connected = success;
    std::cout << "Command channel " << (success ? "connected" : "failed") << std::endl;
}
```

### Using in Delegate

```cpp
class MyDelegate : public IZoomVideoSDKDelegate {
private:
    CommandHandler* m_cmdHandler;
    
public:
    MyDelegate(IZoomVideoSDK* sdk) {
        m_cmdHandler = new CommandHandler(sdk);
        
        // Set message handler
        m_cmdHandler->SetMessageHandler([this](IZoomVideoSDKUser* sender, 
                                                const std::wstring& cmd) {
            HandleCommand(sender, cmd);
        });
    }
    
    void onSessionJoin() override {
        // Send hello to all participants
        m_cmdHandler->SendToAll(L"hello");
    }
    
    void onCommandReceived(IZoomVideoSDKUser* sender, const zchar_t* strCmd) override {
        m_cmdHandler->OnCommandReceived(sender, strCmd);
    }
    
    void onCommandChannelConnectResult(bool isSuccess) override {
        m_cmdHandler->OnConnectResult(isSuccess);
    }
    
private:
    void HandleCommand(IZoomVideoSDKUser* sender, const std::wstring& cmd) {
        // Parse and handle commands
        if (cmd == L"ping") {
            m_cmdHandler->SendToUser(sender, L"pong");
        }
        else if (cmd.find(L"action:") == 0) {
            // Handle action command
            std::wstring action = cmd.substr(7);
            ProcessAction(action);
        }
    }
    
    void ProcessAction(const std::wstring& action) {
        std::wcout << L"Processing action: " << action << std::endl;
    }
};
```
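
The `if`/`else if` chain in `HandleCommand` grows with every new command. One alternative is a lookup table keyed on the text before the first `:`. This is a sketch under that format assumption; `CommandRouter` is a hypothetical helper, templated on the sender type so it could be used as `CommandRouter<IZoomVideoSDKUser*>`.

```cpp
#include <functional>
#include <map>
#include <string>
#include <utility>

// Hypothetical router. Assumption: commands look like "verb" or "verb:argument".
template <typename Sender>
class CommandRouter {
public:
    using Handler = std::function<void(Sender, const std::wstring&)>;

    void On(const std::wstring& verb, Handler handler) {
        m_handlers[verb] = std::move(handler);
    }

    // Returns false when no handler is registered for the verb.
    bool Dispatch(Sender sender, const std::wstring& cmd) const {
        const auto colon = cmd.find(L':');
        const std::wstring verb = cmd.substr(0, colon);
        const std::wstring arg =
            (colon == std::wstring::npos) ? std::wstring() : cmd.substr(colon + 1);

        const auto it = m_handlers.find(verb);
        if (it == m_handlers.end()) {
            return false;
        }
        it->second(sender, arg);
        return true;
    }

private:
    std::map<std::wstring, Handler> m_handlers;
};
```

With this in place, `ping` and `action` would each be registered once in the delegate's constructor, and `HandleCommand` would reduce to a single `Dispatch` call.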

---

## JSON Command Pattern

For structured data, encode commands as JSON. This example uses JsonCpp:

```cpp
#include <json/json.h>

// Send JSON command
void SendJsonCommand(CommandHandler* handler, const std::string& type, 
                     const Json::Value& data) {
    Json::Value root;
    root["type"] = type;
    root["data"] = data;
    
    Json::StreamWriterBuilder builder;
    std::string jsonStr = Json::writeString(builder, root);
    std::wstring wideStr(jsonStr.begin(), jsonStr.end());
    
    handler->SendToAll(wideStr);
}

// Receive and parse JSON
void HandleJsonCommand(const std::wstring& cmd) {
    std::string narrowStr(cmd.begin(), cmd.end());
    
    Json::Value root;
    Json::CharReaderBuilder builder;
    std::istringstream stream(narrowStr);
    
    if (Json::parseFromStream(builder, stream, &root, nullptr)) {
        std::string type = root["type"].asString();
        Json::Value data = root["data"];
        
        if (type == "position") {
            int x = data["x"].asInt();
            int y = data["y"].asInt();
            // Handle position update
        }
    }
}

// Usage
Json::Value posData;
posData["x"] = 100;
posData["y"] = 200;
SendJsonCommand(cmdHandler, "position", posData);
```

---

## IZoomVideoSDKCmdChannel Methods

| Method | Returns | Description |
|--------|---------|-------------|
| `sendCommand(user, cmd)` | `ZoomVideoSDKErrors` | Send `cmd` to `user`; pass `nullptr` to send to all participants |

---

## Rate Limiting

The command channel is limited to **60 messages/second**. To stay under the limit, enforce a minimum interval between sends:

```cpp
class RateLimitedSender {
    std::chrono::steady_clock::time_point m_lastSend;
    static const int MIN_INTERVAL_MS = 17;  // ~60/sec
    
public:
    bool SendWithRateLimit(CommandHandler* handler, const std::wstring& cmd) {
        auto now = std::chrono::steady_clock::now();
        auto elapsed = std::chrono::duration_cast<std::chrono::milliseconds>(
            now - m_lastSend).count();
        
        if (elapsed < MIN_INTERVAL_MS) {
            std::this_thread::sleep_for(
                std::chrono::milliseconds(MIN_INTERVAL_MS - elapsed));
        }
        
        m_lastSend = std::chrono::steady_clock::now();
        return handler->SendToAll(cmd);
    }
};
```
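
`RateLimitedSender` sleeps, which may be undesirable on a UI thread. A non-blocking alternative is a sliding-window limiter that reports whether a send is allowed right now. This sketch uses a hypothetical `SlidingWindowLimiter`; the count and window are constructor parameters so they can be set to whatever limit your SDK version documents.

```cpp
#include <chrono>
#include <cstddef>
#include <deque>

// Hypothetical non-blocking limiter; not thread-safe.
class SlidingWindowLimiter {
public:
    using Clock = std::chrono::steady_clock;

    SlidingWindowLimiter(std::size_t maxSends, Clock::duration window)
        : m_maxSends(maxSends), m_window(window) {}

    // Returns true and records the send if fewer than maxSends
    // were recorded within the last window.
    bool TryAcquire(Clock::time_point now = Clock::now()) {
        while (!m_sent.empty() && now - m_sent.front() >= m_window) {
            m_sent.pop_front();  // Expired timestamps no longer count
        }
        if (m_sent.size() >= m_maxSends) {
            return false;
        }
        m_sent.push_back(now);
        return true;
    }

private:
    std::size_t m_maxSends;
    Clock::duration m_window;
    std::deque<Clock::time_point> m_sent;
};
```

Unlike a fixed interval, this allows short bursts. When `TryAcquire` returns `false`, the caller decides whether to queue the command or drop it (dropping is often fine for position updates that will soon be superseded).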

---

## Common Issues

### Commands Not Received

**Cause**: Commands were sent before the command channel connected

**Fix**: Wait for `onCommandChannelConnectResult(true)` before sending:
```cpp
void onCommandChannelConnectResult(bool isSuccess) override {
    if (isSuccess) {
        // Now safe to send commands
    }
}
```
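
If other parts of the app may send before that callback fires, one option is to buffer commands and flush them on connect. A minimal sketch: `PendingSender` is a hypothetical helper, the injected function is assumed to wrap something like `CommandHandler::SendToAll`, and all calls are assumed to happen on one thread.

```cpp
#include <cstddef>
#include <deque>
#include <functional>
#include <string>
#include <utility>

// Hypothetical helper; assumes single-threaded use.
class PendingSender {
public:
    using SendFn = std::function<bool(const std::wstring&)>;

    explicit PendingSender(SendFn send) : m_send(std::move(send)) {}

    // Always queues first so earlier commands keep their order.
    void Send(const std::wstring& cmd) {
        m_pending.push_back(cmd);
        Flush();
    }

    // Forward onCommandChannelConnectResult here.
    void OnConnectResult(bool success) {
        m_connected = success;
        Flush();
    }

    std::size_t PendingCount() const { return m_pending.size(); }

private:
    // Stops at the first failure and keeps that command for the next flush.
    void Flush() {
        while (m_connected && !m_pending.empty() && m_send(m_pending.front())) {
            m_pending.pop_front();
        }
    }

    SendFn m_send;
    std::deque<std::wstring> m_pending;
    bool m_connected = false;
};
```

A large backlog flushes all at once, so combine this with rate limiting if many commands can pile up.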

### Error 8 (Too Frequent)

**Cause**: Exceeding the 60 messages/second limit

**Fix**: Throttle sends (see [Rate Limiting](#rate-limiting))
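
For the occasional command that still hits the limit, a bounded retry with exponential backoff may help. This sketch assumes `send` wraps `sendCommand` and returns its error code as an `int`; `SendWithBackoff` and `kTooFrequent` are hypothetical names, and real code should compare against the matching `ZoomVideoSDKErrors` value instead of a literal.

```cpp
#include <chrono>
#include <functional>
#include <thread>

// Hypothetical constant for error 8; prefer the SDK enum value in real code.
constexpr int kTooFrequent = 8;

// Calls send() up to maxAttempts times, doubling the delay between tries.
// Only "too frequent" is retried; any other result is returned immediately.
// Blocks the calling thread while waiting.
int SendWithBackoff(const std::function<int()>& send, int maxAttempts,
                    std::chrono::milliseconds delay) {
    int err = send();
    for (int attempt = 1; attempt < maxAttempts && err == kTooFrequent; ++attempt) {
        std::this_thread::sleep_for(delay);
        delay *= 2;
        err = send();
    }
    return err;
}
```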

### Unicode Issues

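**Cause**: Mismatch between narrow (`char`) and wide (`wchar_t`) strings, such as copying UTF-8 bytes directly into a `std::wstring`

**Fix**: Use `std::wstring` and wide string literals consistently: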
```cpp
m_cmdChannel->sendCommand(user, L"message");  // Wide string literal
```
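
When the text starts out as a UTF-8 `std::string`, `std::wstring(s.begin(), s.end())` only works for ASCII because it widens bytes rather than decoding characters. On Windows, `MultiByteToWideChar` with `CP_UTF8` is the usual route; the hypothetical `Utf8ToWide` sketched here just shows what the decoding involves and does not reject overlong encodings or encoded surrogates.

```cpp
#include <cstddef>
#include <cstdint>
#include <stdexcept>
#include <string>

// Hypothetical, simplified decoder. Throws on truncated or malformed sequences;
// overlong forms and encoded surrogates are not detected.
std::wstring Utf8ToWide(const std::string& in) {
    std::wstring out;
    for (std::size_t i = 0; i < in.size();) {
        const auto lead = static_cast<unsigned char>(in[i]);
        std::uint32_t cp = 0;
        std::size_t extra = 0;  // Number of continuation bytes
        if (lead < 0x80) { cp = lead; }
        else if ((lead & 0xE0) == 0xC0) { cp = lead & 0x1F; extra = 1; }
        else if ((lead & 0xF0) == 0xE0) { cp = lead & 0x0F; extra = 2; }
        else if ((lead & 0xF8) == 0xF0) { cp = lead & 0x07; extra = 3; }
        else { throw std::invalid_argument("invalid UTF-8 lead byte"); }

        if (i + extra >= in.size()) {
            throw std::invalid_argument("truncated UTF-8 sequence");
        }
        for (std::size_t k = 1; k <= extra; ++k) {
            const auto next = static_cast<unsigned char>(in[i + k]);
            if ((next & 0xC0) != 0x80) {
                throw std::invalid_argument("invalid UTF-8 continuation byte");
            }
            cp = (cp << 6) | (next & 0x3F);
        }
        if (cp > 0x10FFFF) {
            throw std::invalid_argument("code point out of range");
        }
        i += extra + 1;

        if (sizeof(wchar_t) == 2 && cp > 0xFFFF) {
            // 16-bit wchar_t (Windows): emit a UTF-16 surrogate pair
            cp -= 0x10000;
            out.push_back(static_cast<wchar_t>(0xD800 + (cp >> 10)));
            out.push_back(static_cast<wchar_t>(0xDC00 + (cp & 0x3FF)));
        } else {
            out.push_back(static_cast<wchar_t>(cp));
        }
    }
    return out;
}
```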

---

## Related Documentation

- [Session Join Pattern](session-join-pattern.md) - Session setup
- [Delegate Methods](../references/delegate-methods.md) - Command callbacks
- [API Reference](../references/windows-reference.md) - Method signatures
