# UI Integration Guide for Zoom Video SDK Windows

This guide covers three different UI approaches for integrating the Zoom Video SDK:

1. **Win32 (Native C++)** - Direct SDK usage, no wrapper
2. **WinForms (C# .NET)** - Requires C++/CLI wrapper
3. **WPF (C# .NET)** - Requires C++/CLI wrapper + BitmapSource conversion

## Quick Comparison

| Aspect | Win32 | WinForms | WPF |
|--------|-------|----------|-----|
| **Language** | C++ | C# | C# |
| **Wrapper Required** | No | Yes (C++/CLI) | Yes (C++/CLI) |
| **Video Rendering** | Canvas API (SDK renders) | Raw Data Pipe (you render) | Raw Data Pipe + BitmapSource |
| **Performance** | Best | Good | Good (extra conversion) |
| **Complexity** | Medium | Medium | Higher |
| **UI Threading** | Win32 message loop | `InvokeRequired` | `Dispatcher` |

---

## Option 1: Win32 (Native C++) - Direct SDK

**No wrapper needed.** The SDK is native C++, so Win32 apps use it directly.

### Architecture

```
┌─────────────────┐     ┌─────────────────┐
│   Win32 Dialog  │────►│  Native C++ SDK │
│   (main.cpp)    │◄────│  (videosdk.dll) │
└─────────────────┘     └─────────────────┘
       HWND              Canvas API
```

### Key Patterns

#### 1. SDK Manager Class (Native C++)

```cpp
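// ZoomSDKManager.h (also include the Zoom Video SDK headers)
#include <windows.h>  // HWND
#include <string>

class CustomZoomDelegate;  // Defined below

class ZoomSDKManager {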
private:
    IZoomVideoSDK* m_pZoomSDK;
    IZoomVideoSDKSession* m_pSession;
    CustomZoomDelegate* m_pDelegate;
    
public:
    bool Initialize();
    bool JoinSession(const std::string& name, const std::string& token, ...);
    bool StartVideo();
    bool StartVideoPreview(HWND hwnd);  // Canvas API!
    bool SubscribeRemoteVideo(HWND hwnd, const std::string& userId);
};
```

#### 2. Delegate Implementation (All 80+ Callbacks)

```cpp
class CustomZoomDelegate : public IZoomVideoSDKDelegate {
private:
    ZoomSDKManager* m_pManager;
    
public:
    explicit CustomZoomDelegate(ZoomSDKManager* manager) : m_pManager(manager) {}
    
    void onSessionJoin() override {
        m_pManager->OnSessionStatusChanged(SessionStatus::InSession, "Joined");
    }
    
    void onUserVideoStatusChanged(IZoomVideoSDKVideoHelper* helper,
                                  IVideoSDKVector<IZoomVideoSDKUser*>* userList) override {
        // Handle video status changes
    }
    
    // ... implement all 80+ callbacks
};
```
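
If the callbacks are pure virtual, every delegate class has to override all of them. One way to write that boilerplate only once is a no-op base class. This is a minimal sketch; `IDemoDelegate`, `NoOpDelegate`, and `StatusDelegate` are hypothetical stand-ins, not SDK types.

```cpp
#include <cassert>
#include <string>
#include <vector>

// Hypothetical stand-in for the SDK delegate interface (the real one is much larger)
class IDemoDelegate {
public:
    virtual ~IDemoDelegate() = default;
    virtual void onSessionJoin() = 0;
    virtual void onSessionLeave() = 0;
    virtual void onError(int code) = 0;
};

// Written once: an empty body for every callback
class NoOpDelegate : public IDemoDelegate {
public:
    void onSessionJoin() override {}
    void onSessionLeave() override {}
    void onError(int) override {}
};

// Application delegate: overrides only the callback it cares about
class StatusDelegate : public NoOpDelegate {
public:
    explicit StatusDelegate(std::vector<std::string>* events) : m_events(events) {
        assert(m_events != nullptr);
    }
    void onSessionJoin() override { m_events->push_back("Joined"); }

private:
    std::vector<std::string>* m_events;  // Not owned
};
```

When an SDK upgrade adds a pure virtual callback, only the no-op class needs a new override.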

#### 3. Video Rendering with Canvas API (SDK-Rendered)

```cpp
// Start video preview - SDK renders directly to HWND
bool ZoomSDKManager::StartVideoPreview(HWND hwnd) {
    IZoomVideoSDKVideoHelper* videoHelper = m_pZoomSDK->getVideoHelper();
    if (!videoHelper) return false;
    
    // SDK renders directly to the window handle
    ZoomVideoSDKErrors ret = videoHelper->startVideoCanvasPreview(hwnd);
    return ret == ZoomVideoSDKErrors_Success;
}

// Subscribe to remote user's video
bool ZoomSDKManager::SubscribeRemoteVideo(HWND hwnd, const std::string& userId) {
    IZoomVideoSDKSession* session = m_pZoomSDK->getSessionInfo();
    IVideoSDKVector<IZoomVideoSDKUser*>* userList = session->getRemoteUsers();
    
    for (int i = 0; i < userList->GetCount(); i++) {
        IZoomVideoSDKUser* user = userList->GetItem(i);
        IZoomVideoSDKCanvas* canvas = user->GetVideoCanvas();
        
        // SDK renders remote video directly to HWND
        canvas->subscribeWithView(hwnd, ZoomVideoSDKVideoAspect_Original, ZoomVideoSDKResolution_Auto);
    }
    return true;
}
```

#### 4. Win32 Dialog with Video Panels

```cpp
// main.cpp - Dialog procedure
INT_PTR CALLBACK MainDialogProc(HWND hDlg, UINT message, WPARAM wParam, LPARAM lParam) {
    switch (message) {
    case WM_INITDIALOG:
        InitializeZoomSDK();
        PopulateDeviceLists(hDlg);
        return TRUE;
        
    case WM_COMMAND:
        switch (LOWORD(wParam)) {
        case IDC_START_VIDEO:
            g_pSDKManager->StartVideo();
            
            // Get HWND of video panel control
            HWND selfVideoHwnd = GetDlgItem(hDlg, IDC_SELF_VIDEO);
            g_pSDKManager->StartVideoPreview(selfVideoHwnd);
            
            HWND remoteVideoHwnd = GetDlgItem(hDlg, IDC_REMOTE_VIDEO);
            g_pSDKManager->SubscribeRemoteVideo(remoteVideoHwnd, "");
            break;
        }
    }
    return FALSE;
}
```

### Win32 Flow Summary

```
1. CreateZoomVideoSDKObj()
2. Initialize SDK with params
3. Create & register CustomZoomDelegate
4. Join session
5. On IDC_START_VIDEO click:
   - startVideo() → transmit your camera
   - startVideoCanvasPreview(selfHwnd) → see yourself
   - subscribeWithView(remoteHwnd) → see others
6. SDK renders directly to HWNDs
```

### Sample Location
```
C:\tempsdk\videosdk-windows-dotnet-desktop-framework-quickstart\
  └── ZoomVideoSDK.Win32\
      ├── main.cpp              # Win32 dialog + event handlers
      ├── ZoomSDKManager.cpp    # SDK wrapper class
      ├── ZoomSDKManager.h      # Header with delegate
      └── main.rc               # Dialog resources
```

---

## Option 2: WinForms (C# + C++/CLI Wrapper)

**Requires C++/CLI bridge** because Zoom SDK is native C++.

### Architecture

```
┌─────────────────┐     ┌─────────────────┐     ┌─────────────────┐
│   C# WinForms   │────►│  C++/CLI Wrapper│────►│  Native C++ SDK │
│   (MainForm.cs) │◄────│ (ZoomSDKManager)│◄────│  (videosdk.dll) │
└─────────────────┘     └─────────────────┘     └─────────────────┘
     Events              gcroot<T^>               Callbacks
     Bitmap^             YUV→RGB                  YUVRawDataI420
```

### Key Patterns

#### 1. C++/CLI Wrapper Class

```cpp
// ZoomSDKManager.h (C++/CLI)
public ref class ZoomSDKManager {
private:
    void* m_pVideoSDK;              // Hide native types
    void* m_pSessionHandler;        // Native callback handler
    
public:
    // Managed events for C# consumption
    event EventHandler<SessionStatusEventArgs^>^ SessionStatusChanged;
    event EventHandler<VideoFrameEventArgs^>^ PreviewVideoReceived;
    event EventHandler<VideoFrameEventArgs^>^ RemoteVideoReceived;
    
    bool Initialize();
    bool JoinSession(String^ name, String^ token, String^ user, String^ pw);
    bool StartVideo();
};
```

#### 2. Native Callback → Managed Event (gcroot pattern)

```cpp
// Native handler stores managed reference via gcroot
class VideoPreviewHandler : public IZoomVideoSDKRawDataPipeDelegate {
private:
    gcroot<ZoomSDKManager^> m_managedHandler;  // Prevents GC
    
public:
    VideoPreviewHandler(ZoomSDKManager^ handler) : m_managedHandler(handler) {}
    
    void onRawDataFrameReceived(YUVRawDataI420* data) override {
        ZoomSDKManager^ handler = static_cast<ZoomSDKManager^>(m_managedHandler);
        if (handler && data) {
            // Convert YUV to Bitmap
            Bitmap^ bitmap = handler->ConvertYUVToBitmap(
                data->GetYBuffer(), data->GetUBuffer(), data->GetVBuffer(),
                data->GetStreamWidth(), data->GetStreamHeight(), ...);
            
            // Fire managed event
            handler->OnPreviewVideoReceived(bitmap);
        }
    }
};
```

#### 3. YUV→RGB Conversion (LockBits for Performance)

```cpp
Bitmap^ ZoomSDKManager::ConvertYUVToBitmap(char* yBuffer, char* uBuffer, char* vBuffer,
                                           int width, int height, ...) {
    Bitmap^ bitmap = gcnew Bitmap(width, height, PixelFormat::Format24bppRgb);
    
    // Lock for direct memory access (100x faster than SetPixel)
    BitmapData^ data = bitmap->LockBits(rect, ImageLockMode::WriteOnly, ...);
    unsigned char* rgbPtr = (unsigned char*)data->Scan0.ToPointer();
    
    for (int y = 0; y < height; y++) {
        for (int x = 0; x < width; x++) {
            // YUV420 → RGB (ITU-R BT.601)
            int Y = yBuffer[y * yStride + x];
            int U = uBuffer[(y/2) * uStride + (x/2)];
            int V = vBuffer[(y/2) * vStride + (x/2)];
            
            int R = (298 * (Y-16) + 409 * (V-128) + 128) >> 8;
            int G = (298 * (Y-16) - 100 * (U-128) - 208 * (V-128) + 128) >> 8;
            int B = (298 * (Y-16) + 516 * (U-128) + 128) >> 8;
            
            // Write BGR (bitmap format)
            rgbPtr[y * stride + x * 3 + 0] = (byte)B;
            rgbPtr[y * stride + x * 3 + 1] = (byte)G;
            rgbPtr[y * stride + x * 3 + 2] = (byte)R;
        }
    }
    
    bitmap->UnlockBits(data);
    return bitmap;
}
```
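
The per-pixel math can be checked without any .NET types. This sketch uses the same BT.601 coefficients and assumes limited-range input (Y in 16-235); `Bgr`, `YuvToBgr`, and `ConvertRow` are hypothetical names.

```cpp
#include <algorithm>
#include <cassert>
#include <cstdint>

struct Bgr { std::uint8_t b, g, r; };  // Hypothetical pixel type

// Clamp the 8.8 fixed-point value first, so a negative number is never shifted
inline std::uint8_t FixedToByte(int value) {
    return static_cast<std::uint8_t>(std::clamp(value, 0, 0xFFFF) >> 8);
}

// Samples arrive as char; reinterpret as unsigned so values >= 128 stay positive
inline Bgr YuvToBgr(char y, char u, char v) {
    const int c = static_cast<unsigned char>(y) - 16;
    const int d = static_cast<unsigned char>(u) - 128;
    const int e = static_cast<unsigned char>(v) - 128;
    return {FixedToByte(298 * c + 516 * d + 128),
            FixedToByte(298 * c - 100 * d - 208 * e + 128),
            FixedToByte(298 * c + 409 * e + 128)};
}

// Convert one row; each U/V sample covers two horizontal pixels
inline void ConvertRow(const char* yRow, const char* uRow, const char* vRow,
                       int width, std::uint8_t* bgrRow) {
    assert(yRow && uRow && vRow && bgrRow);
    for (int x = 0; x < width; ++x) {
        const Bgr p = YuvToBgr(yRow[x], uRow[x / 2], vRow[x / 2]);
        bgrRow[x * 3 + 0] = p.b;
        bgrRow[x * 3 + 1] = p.g;
        bgrRow[x * 3 + 2] = p.r;
    }
}
```

Clamping matters for bright pixels: with Y = 255 and neutral chroma the formula yields 278, which a plain byte cast would wrap to 22 (nearly black).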

#### 4. C# Consumer (WinForms)

```csharp
// MainForm.cs
public partial class MainForm : Form {
    private ZoomSDKInterop _zoomSDK;
    
    public MainForm() {
        InitializeComponent();
        InitializeZoomSDK();
    }
    
    private void InitializeZoomSDK() {
        _zoomSDK = new ZoomSDKInterop();
        
        // Subscribe to events
        _zoomSDK.SessionJoined += OnSessionJoined;
        _zoomSDK.PreviewVideoReceived += OnPreviewVideo;
        _zoomSDK.RemoteVideoReceived += OnRemoteVideo;
        
        _zoomSDK.Initialize();
    }
    
    private void OnPreviewVideo(object sender, VideoFrameEventArgs e) {
        // Must marshal to UI thread
        if (InvokeRequired) {
            BeginInvoke(new Action(() => OnPreviewVideo(sender, e)));
            return;
        }
        
        // Display bitmap in PictureBox
        _selfVideoPanel.Image?.Dispose();
        _selfVideoPanel.Image = e.Frame;
    }
}
```

### WinForms Flow Summary

```
C# Layer:
1. new ZoomSDKInterop() → creates C++/CLI ZoomSDKManager
2. Subscribe to events (SessionJoined, PreviewVideoReceived, etc.)
3. _zoomSDK.Initialize() → SDK init
4. _zoomSDK.JoinSession(...) → join
5. _zoomSDK.StartVideo() → start camera + preview

C++/CLI Layer:
1. Creates native SDK via CreateZoomVideoSDKObj()
2. Creates VideoPreviewHandler with gcroot<ZoomSDKManager^>
3. Starts Raw Data Pipe subscription
4. onRawDataFrameReceived → YUV→RGB → fires PreviewVideoReceived event

C# Layer (UI Thread):
1. OnPreviewVideo receives Bitmap
2. Checks InvokeRequired for thread safety
3. Sets PictureBox.Image = bitmap
```

### Sample Location
```
C:\tempsdk\videosdk-windows-dotnet-desktop-framework-quickstart\
  ├── ZoomVideoSDK.Wrapper\         # C++/CLI Bridge
  │   ├── ZoomSDKManager.h          # Managed class definition
  │   └── ZoomSDKManager.cpp        # Native ↔ Managed bridge
  │
  └── ZoomVideoSDK.WinForms\        # C# WinForms App
      ├── ZoomSDKInterop.cs         # High-level C# wrapper
      ├── MainForm.cs               # UI + event handlers
      └── Program.cs                # Entry point
```

---

## Option 3: WPF (C# + C++/CLI Wrapper)

**Same C++/CLI wrapper as WinForms**, but with additional WPF-specific handling.

### Architecture

```
┌─────────────────┐     ┌─────────────────┐     ┌─────────────────┐     ┌─────────────────┐
│    C# WPF       │────►│  C# Interop     │────►│  C++/CLI Wrapper│────►│  Native C++ SDK │
│  (MainWindow)   │◄────│ (ZoomSDKInterop)│◄────│ (ZoomSDKManager)│◄────│  (videosdk.dll) │
└─────────────────┘     └─────────────────┘     └─────────────────┘     └─────────────────┘
     BitmapSource        Bitmap→BitmapSource     gcroot<T^>              Callbacks
     Dispatcher          Conversion              YUV→RGB                 YUVRawDataI420
```

### Key Differences from WinForms

| Aspect | WinForms | WPF |
|--------|----------|-----|
| **Video Type** | `System.Drawing.Bitmap` | `System.Windows.Media.Imaging.BitmapSource` |
| **UI Thread** | `InvokeRequired` + `BeginInvoke` | `Dispatcher.CheckAccess()` + `Dispatcher.BeginInvoke` |
| **Image Control** | `PictureBox.Image` | `Image.Source` |
| **Extra Step** | None | Bitmap → BitmapSource conversion |

### Key Patterns

#### 1. WPF-Specific Event Args

```csharp
// WPF uses BitmapSource instead of Bitmap
public class VideoFrameEventArgs : EventArgs {
    public BitmapSource Frame { get; set; }  // WPF type
    public string UserId { get; set; }
    
    public VideoFrameEventArgs(BitmapSource frame, string userId) {
        Frame = frame;
        UserId = userId;
    }
}
```

#### 2. Bitmap → BitmapSource Conversion

```csharp
// ZoomSDKInterop.cs (WPF version)
private BitmapSource ConvertBitmapToBitmapSource(Bitmap bitmap) {
    if (bitmap == null) return null;
    
    using (var memory = new MemoryStream()) {
        bitmap.Save(memory, System.Drawing.Imaging.ImageFormat.Png);
        memory.Position = 0;
        
        var bitmapImage = new BitmapImage();
        bitmapImage.BeginInit();
        bitmapImage.StreamSource = memory;
        bitmapImage.CacheOption = BitmapCacheOption.OnLoad;
        bitmapImage.EndInit();
        bitmapImage.Freeze();  // Make thread-safe for WPF
        
        return bitmapImage;
    }
}

// Event handler bridges C++/CLI Bitmap to WPF BitmapSource
_sdkManager.PreviewVideoReceived += (sender, e) => {
    var wpfFrame = ConvertBitmapToBitmapSource(e.Frame);
    PreviewVideoReceived?.Invoke(this, new VideoFrameEventArgs(wpfFrame, "self"));
};
```

#### 3. WPF Dispatcher for UI Thread

```csharp
// MainWindow.xaml.cs
private void OnPreviewVideoReceived(object sender, VideoFrameEventArgs e) {
    // WPF uses Dispatcher instead of InvokeRequired
    if (!Dispatcher.CheckAccess()) {
        Dispatcher.BeginInvoke(new Action<object, VideoFrameEventArgs>(OnPreviewVideoReceived), sender, e);
        return;
    }
    
    // Frame throttling (~30fps)
    if (DateTime.Now - _lastPreviewVideoUpdate < _videoUpdateInterval) return;
    _lastPreviewVideoUpdate = DateTime.Now;
    
    if (e.Frame != null) {
        SelfVideoImage.Source = e.Frame;  // WPF Image control
    }
}
```
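
The handler above drops frames only after they have been converted and dispatched. The same check could run in the native callback, before the YUV→RGB work. This is a minimal sketch with a hypothetical `FrameThrottle` class, assuming one instance per video stream, called from a single thread.

```cpp
#include <cassert>
#include <chrono>
#include <optional>

// Hypothetical helper: lets at most one frame through per interval
class FrameThrottle {
public:
    using Clock = std::chrono::steady_clock;  // Monotonic, unlike wall-clock time

    explicit FrameThrottle(Clock::duration interval) : m_interval(interval) {
        assert(interval > Clock::duration::zero());
    }

    // Returns true if the frame should be processed, and records the time if so
    bool ShouldEmit(Clock::time_point now) {
        if (m_last && now - *m_last < m_interval) return false;
        m_last = now;
        return true;
    }

private:
    Clock::duration m_interval;
    std::optional<Clock::time_point> m_last;  // Empty until the first frame
};
```

With a 33 ms interval (about 30 fps), the callback would start with `if (!throttle.ShouldEmit(FrameThrottle::Clock::now())) return;`.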

#### 4. Alternative: WriteableBitmap (Higher Performance)

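To skip the per-frame PNG encode and decode, write pixels directly into a `WriteableBitmap`. This example fills a solid red error placeholder (the `message` parameter is unused) and requires **Allow unsafe code** in the project settings: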

```csharp
private BitmapSource CreateErrorBitmapSource(int width, int height, string message) {
    var writeableBitmap = new WriteableBitmap(width, height, 96, 96, PixelFormats.Bgr24, null);
    writeableBitmap.Lock();
    
    unsafe {
        byte* backBuffer = (byte*)writeableBitmap.BackBuffer;
        int stride = writeableBitmap.BackBufferStride;
        
        for (int y = 0; y < height; y++) {
            for (int x = 0; x < width; x++) {
                byte* pixel = backBuffer + y * stride + x * 3;
                pixel[0] = 0;    // Blue
                pixel[1] = 0;    // Green
                pixel[2] = 255;  // Red
            }
        }
    }
    
    writeableBitmap.AddDirtyRect(new Int32Rect(0, 0, width, height));
    writeableBitmap.Unlock();
    writeableBitmap.Freeze();  // Thread-safe
    
    return writeableBitmap;
}
```
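
Rows are addressed through the stride rather than `width * 3` because they may be padded. This sketch assumes 4-byte row alignment to show the effect; real code should read `BackBufferStride` (or `BitmapData.Stride`). `AlignedStride` and `FillBgr24` are hypothetical helpers.

```cpp
#include <cassert>
#include <cstddef>
#include <cstdint>
#include <vector>

// Assumption: each 24-bit row is rounded up to a multiple of 4 bytes
inline std::size_t AlignedStride(std::size_t width) {
    return (width * 3 + 3) / 4 * 4;
}

// Writes one color to every pixel and leaves the padding bytes untouched
inline void FillBgr24(std::vector<std::uint8_t>& buffer, std::size_t width,
                      std::size_t height, std::size_t stride,
                      std::uint8_t b, std::uint8_t g, std::uint8_t r) {
    assert(stride >= width * 3 && buffer.size() >= stride * height);
    for (std::size_t y = 0; y < height; ++y) {
        for (std::size_t x = 0; x < width; ++x) {
            std::uint8_t* pixel = buffer.data() + y * stride + x * 3;
            pixel[0] = b;
            pixel[1] = g;
            pixel[2] = r;
        }
    }
}
```

A 5-pixel row holds 15 bytes of color but has a 16-byte stride, so indexing by `width * 3` would shift each row one byte further and skew the image.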

### WPF Flow Summary

```
Same as WinForms, with these differences:

C# WPF Interop Layer:
1. Receives Bitmap from C++/CLI wrapper
2. Converts Bitmap → BitmapSource (PNG stream or WriteableBitmap)
3. Calls Freeze() to make cross-thread safe
4. Fires WPF-compatible event

MainWindow (UI Thread):
1. OnPreviewVideoReceived receives BitmapSource
2. Checks Dispatcher.CheckAccess() for thread safety
3. Sets Image.Source = bitmapSource
```

### Sample Location
```
C:\tempsdk\videosdk-windows-dotnet-desktop-framework-quickstart\
  ├── ZoomVideoSDK.Wrapper\         # C++/CLI Bridge (shared with WinForms)
  │   ├── ZoomSDKManager.h
  │   └── ZoomSDKManager.cpp
  │
  └── ZoomVideoSDK.WPF\             # C# WPF App
      ├── ZoomSDKInterop.cs         # WPF-specific interop (BitmapSource)
      ├── MainWindow.xaml           # XAML layout
      ├── MainWindow.xaml.cs        # Code-behind with Dispatcher
      └── App.xaml                  # Application entry
```

---

## Decision Matrix

| If you need... | Use | Why |
|----------------|-----|-----|
| **Best performance** | Win32 | Canvas API, SDK renders directly |
| **C++ codebase** | Win32 | No interop overhead |
| **Existing WinForms app** | WinForms + C++/CLI | Natural integration |
| **Modern .NET UI** | WPF + C++/CLI | XAML, data binding |
| **Cross-platform .NET** | Consider Avalonia | WPF-like, cross-platform UI; the C++/CLI wrapper itself remains Windows-only |

---

## C++/CLI Wrapper Patterns (For .NET Integration)

This section covers **general C++/CLI wrapping patterns** that apply to any native C++ library, not just the Zoom SDK.

### When to Use C++/CLI

| Scenario | Solution |
|----------|----------|
| Native C++ library → C# app | C++/CLI wrapper (this guide) |
| C library → C# app | P/Invoke (simpler, no wrapper needed) |
| COM library → C# app | COM Interop |
| .NET library → C++ app | Reverse P/Invoke or COM |

### Project Setup

1. **Create C++/CLI Class Library**:
   - Visual Studio → New Project → "CLR Class Library (.NET Framework)"
   - Or add `/clr` to existing C++ project

2. **Project Properties**:
   ```
   Configuration Properties → General:
   - Common Language Runtime Support: /clr
   - .NET Target Framework: v4.8
   
   C/C++ → General:
   - Additional Include Directories: path\to\native\sdk\include
   
   Linker → General:
   - Additional Library Directories: path\to\native\sdk\lib
   
   Linker → Input:
   - Additional Dependencies: native_sdk.lib
   ```

3. **File Structure**:
   ```
   MyWrapper/
   ├── MyWrapper.h         # Managed ref class definition
   ├── MyWrapper.cpp       # Implementation
   ├── NativeCallbacks.h   # Native callback classes with gcroot
   └── Stdafx.h            # Precompiled header
   ```

---

### Pattern 1: Basic Wrapper Structure

**Goal**: Expose native C++ class to C#

```cpp
// MyWrapper.h (C++/CLI)
#pragma once
#include <msclr\marshal_cppstd.h>  // For string conversion

using namespace System;
using namespace System::Runtime::InteropServices;

namespace MyLibraryWrapper {

    // Forward declare native types (hide from C#)
    class NativeClass;  // Don't #include native headers here!

    public ref class ManagedWrapper {
    private:
        NativeClass* m_pNative;  // Raw pointer to native object
        bool m_disposed;

    public:
        ManagedWrapper();
        ~ManagedWrapper();       // Destructor (IDisposable.Dispose)
        !ManagedWrapper();       // Finalizer (destructor fallback)

        // Managed methods that wrap native calls
        bool Initialize();
        void DoSomething(String^ param);
        String^ GetResult();
    };
}
```

```cpp
// MyWrapper.cpp
#include "stdafx.h"
#include "MyWrapper.h"
#include "native_sdk.h"  // Include native headers in .cpp only!

namespace MyLibraryWrapper {

    ManagedWrapper::ManagedWrapper() : m_pNative(nullptr), m_disposed(false) {
        m_pNative = new NativeClass();
    }

    ManagedWrapper::~ManagedWrapper() {
        this->!ManagedWrapper();  // Call finalizer
        m_disposed = true;
    }

    ManagedWrapper::!ManagedWrapper() {
        if (m_pNative) {
            delete m_pNative;
            m_pNative = nullptr;
        }
    }

    bool ManagedWrapper::Initialize() {
        if (!m_pNative) return false;
        return m_pNative->init() == 0;  // Native returns 0 for success
    }

    void ManagedWrapper::DoSomething(String^ param) {
        if (!m_pNative) return;
        
        // Convert managed String^ to native std::wstring
        std::wstring nativeParam = msclr::interop::marshal_as<std::wstring>(param);
        m_pNative->doSomething(nativeParam.c_str());
    }

    String^ ManagedWrapper::GetResult() {
        if (!m_pNative) return nullptr;
        
        // Convert native wchar_t* to managed String^
        const wchar_t* result = m_pNative->getResult();
        return result ? gcnew String(result) : nullptr;
    }
}
```

---

### Pattern 2: Opaque void* Pointers

**Goal**: Hide native types from managed headers (prevents header dependency leaks)

```cpp
// In .h file - use void* to hide native types
private:
    void* m_pNativeSDK;     // Actually INativeSDK*
    void* m_pNativeSession; // Actually INativeSession*

// In .cpp file - cast back to real types
bool ManagedWrapper::JoinSession() {
    INativeSDK* sdk = static_cast<INativeSDK*>(m_pNativeSDK);
    INativeSession* session = sdk->joinSession(...);
    m_pNativeSession = static_cast<void*>(session);
    return session != nullptr;
}
```

**Why**: Native SDK headers often have complex dependencies. Using `void*` means you only need to `#include` native headers in the `.cpp` file, not the `.h` file. This prevents compile errors in consuming C# projects.
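
The pattern can be sketched in standard C++ with both halves in one file. `SessionWrapper` and `FakeNativeSdk` are hypothetical; the point is that every use of the pointer, including `delete`, casts back to the real type first.

```cpp
#include <cassert>
#include <string>

// ---- Header half: no native type is named here ----
class SessionWrapper {
public:
    SessionWrapper();
    ~SessionWrapper();
    SessionWrapper(const SessionWrapper&) = delete;  // Sole owner of the pointer
    SessionWrapper& operator=(const SessionWrapper&) = delete;

    bool Join(const std::string& name);
    std::string CurrentSession() const;

private:
    void* m_pNative;  // Actually FakeNativeSdk*
};

// ---- Implementation half: the native type is visible ----
namespace {
struct FakeNativeSdk { std::string session; };  // Hypothetical native SDK object

// Keep the cast in one place
FakeNativeSdk* Native(void* p) {
    assert(p != nullptr);
    return static_cast<FakeNativeSdk*>(p);
}
}  // namespace

SessionWrapper::SessionWrapper() : m_pNative(new FakeNativeSdk()) {}

// Deleting through void* would not run the destructor, so cast first
SessionWrapper::~SessionWrapper() { delete Native(m_pNative); }

bool SessionWrapper::Join(const std::string& name) {
    if (name.empty()) return false;
    Native(m_pNative)->session = name;
    return true;
}

std::string SessionWrapper::CurrentSession() const { return Native(m_pNative)->session; }
```

The trade-off is type safety: the compiler cannot catch a wrong cast, so a forward declaration (Pattern 1) is preferable when the type name is easy to declare.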

---

### Pattern 3: gcroot<T^> for Native→Managed Callbacks

**Goal**: Native code needs to call back into managed code

```cpp
// NativeCallbacks.h
#pragma once
#include <vcclr.h>  // For gcroot

// Forward declare the managed class
namespace MyLibraryWrapper { ref class ManagedWrapper; }

// Native class that implements SDK callback interface
class NativeEventHandler : public INativeEventListener {
private:
    gcroot<MyLibraryWrapper::ManagedWrapper^> m_managed;  // GC-safe ref

public:
    NativeEventHandler(MyLibraryWrapper::ManagedWrapper^ wrapper) 
        : m_managed(wrapper) {}

    // Native callback (called by SDK on background thread)
    void onEvent(int eventCode, const wchar_t* message) override {
        // Get managed reference (prevents GC during callback)
        MyLibraryWrapper::ManagedWrapper^ wrapper = m_managed;
        if (wrapper) {
            wrapper->FireManagedEvent(eventCode, gcnew String(message));
        }
    }

    void onDataReceived(const unsigned char* data, int length) override {
        MyLibraryWrapper::ManagedWrapper^ wrapper = m_managed;
        if (wrapper) {
            // Copy native data to managed array
            array<Byte>^ managedData = gcnew array<Byte>(length);
            Marshal::Copy(IntPtr((void*)data), managedData, 0, length);
            wrapper->FireDataEvent(managedData);
        }
    }
};
```

```cpp
// In ManagedWrapper.h - add events
public ref class ManagedWrapper {
public:
    // Managed events for C# consumption
    event EventHandler<EventArgs^>^ SomethingHappened;
    event EventHandler<DataEventArgs^>^ DataReceived;

internal:
    // Called by native callback handler
    void FireManagedEvent(int code, String^ message);
    void FireDataEvent(array<Byte>^ data);
};
```

**Critical**: `gcroot<T^>` prevents the .NET garbage collector from moving/collecting the managed object while native code holds a reference. Without it, callbacks will crash.
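
The wrapper owns the handler, and the handler's `gcroot` keeps the wrapper alive. The sketch below models that loop with `std::shared_ptr` as an analogy (reference counting swapped in for the GC); `Wrapper` and `Handler` are hypothetical types.

```cpp
#include <cassert>
#include <memory>

class Wrapper;

// Hypothetical native handler; the shared_ptr plays the role of gcroot<T^>
struct Handler {
    std::shared_ptr<Wrapper> owner;
};

class Wrapper : public std::enable_shared_from_this<Wrapper> {
public:
    explicit Wrapper(bool* destroyed) : m_destroyed(destroyed) { assert(destroyed); }
    ~Wrapper() { *m_destroyed = true; }  // Analogous to the finalizer running

    // Creates the loop: wrapper -> handler -> wrapper
    void Subscribe() { m_handler = std::make_unique<Handler>(Handler{shared_from_this()}); }

    // Explicit cleanup deletes the handler and so breaks the loop
    void Dispose() {
        auto keepAlive = shared_from_this();  // Stay valid until this call returns
        m_handler.reset();
    }

private:
    bool* m_destroyed;
    std::unique_ptr<Handler> m_handler;
};
```

After `Subscribe()`, dropping the last outside reference does not destroy the wrapper; only `Dispose()` releases it.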

---

### Pattern 4: Destructor + Finalizer (IDisposable)

**Goal**: Guarantee native resource cleanup

```cpp
public ref class ManagedWrapper {
private:
    NativeClass* m_pNative;
    NativeEventHandler* m_pHandler;  // Must also be cleaned up
    bool m_disposed;

public:
    // Destructor - called by Dispose() or 'using' statement
    ~ManagedWrapper() {
        if (!m_disposed) {
            this->!ManagedWrapper();  // Call finalizer logic
            m_disposed = true;
            GC::SuppressFinalize(this);  // No need for finalizer now
        }
    }

    // Finalizer - called by GC if Dispose wasn't called
    !ManagedWrapper() {
        // Clean up in reverse order of creation
        if (m_pHandler) {
            delete m_pHandler;
            m_pHandler = nullptr;
        }
        if (m_pNative) {
            m_pNative->shutdown();  // SDK cleanup
            delete m_pNative;
            m_pNative = nullptr;
        }
    }
};
```

**C# Usage**:
```csharp
// Option 1: Explicit dispose
var wrapper = new ManagedWrapper();
try {
    wrapper.Initialize();
    // use wrapper...
} finally {
    wrapper.Dispose();  // Calls ~ManagedWrapper()
}

// Option 2: using statement (preferred)
using (var wrapper = new ManagedWrapper()) {
    wrapper.Initialize();
    // use wrapper...
}  // Dispose() called automatically
```
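
Cleanup code should be safe to call twice and should stop callbacks before the handler is freed. This standard C++ sketch logs each step to make the order visible; `FakeSdk`, `LoggingHandler`, and `Owner` are hypothetical, and it assumes an SDK may fire a final callback during shutdown.

```cpp
#include <cassert>
#include <memory>
#include <string>
#include <vector>

using StepLog = std::vector<std::string>;

struct LoggingHandler {  // Hypothetical callback handler
    explicit LoggingHandler(StepLog& steps) : steps(steps) {}
    ~LoggingHandler() { steps.push_back("delete handler"); }
    void onEvent() { steps.push_back("callback"); }
    StepLog& steps;
};

class FakeSdk {  // Hypothetical native SDK
public:
    explicit FakeSdk(StepLog& steps) : m_steps(steps) {}
    ~FakeSdk() { m_steps.push_back("delete sdk"); }
    void addListener(LoggingHandler* h) { assert(h); m_listener = h; }
    void removeListener() { m_listener = nullptr; m_steps.push_back("removeListener"); }
    void shutdown() {
        if (m_listener) m_listener->onEvent();  // Late callback, if still registered
        m_steps.push_back("shutdown");
    }

private:
    StepLog& m_steps;
    LoggingHandler* m_listener = nullptr;
};

class Owner {
public:
    explicit Owner(StepLog& steps)
        : m_sdk(std::make_unique<FakeSdk>(steps)),
          m_handler(std::make_unique<LoggingHandler>(steps)) {
        m_sdk->addListener(m_handler.get());
    }
    ~Owner() { Close(); }

    void Close() {
        if (!m_sdk) return;       // Second call is a no-op
        m_sdk->removeListener();  // Stop callbacks first
        m_sdk->shutdown();
        m_handler.reset();        // Then delete in reverse order of creation
        m_sdk.reset();
    }

private:
    std::unique_ptr<FakeSdk> m_sdk;
    std::unique_ptr<LoggingHandler> m_handler;
};
```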

---

### Pattern 5: String Conversion

**Goal**: Convert between managed String^ and native strings

```cpp
#include <msclr\marshal_cppstd.h>
#include <cstring>  // strlen
#include <string>

// Managed String^ → Native std::wstring
void SetName(String^ name) {
    std::wstring nativeName = msclr::interop::marshal_as<std::wstring>(name);
    m_pNative->setName(nativeName.c_str());
}

// Managed String^ → Native std::string (UTF-8)
void SetNameUtf8(String^ name) {
    std::string nativeName = msclr::interop::marshal_as<std::string>(name);
    m_pNative->setNameUtf8(nativeName.c_str());
}

// Native wchar_t* → Managed String^
String^ GetName() {
    const wchar_t* name = m_pNative->getName();
    return name ? gcnew String(name) : nullptr;
}

// Native char* (UTF-8) → Managed String^
String^ GetNameUtf8() {
    const char* name = m_pNative->getNameUtf8();
    return name ? gcnew String(name, 0, strlen(name), System::Text::Encoding::UTF8) : nullptr;
}
```
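
Managed strings are UTF-16, so a UTF-8 API needs real re-encoding rather than a narrowing cast. This sketch (hypothetical `Utf16ToUtf8`) shows what that step involves; production code would normally use `Encoding::UTF8` or `WideCharToMultiByte` with `CP_UTF8`.

```cpp
#include <cassert>
#include <cstddef>
#include <string>

// Illustrative encoder; unpaired surrogates become U+FFFD
std::string Utf16ToUtf8(const std::u16string& in) {
    std::string out;
    for (std::size_t i = 0; i < in.size(); ++i) {
        char32_t cp = in[i];
        const bool high = cp >= 0xD800 && cp <= 0xDBFF;
        if (high && i + 1 < in.size() && in[i + 1] >= 0xDC00 && in[i + 1] <= 0xDFFF) {
            // Combine a surrogate pair into one code point
            cp = 0x10000 + ((cp - 0xD800) << 10) + (in[++i] - 0xDC00);
        } else if (cp >= 0xD800 && cp <= 0xDFFF) {
            cp = 0xFFFD;
        }
        assert(cp <= 0x10FFFF);

        if (cp < 0x80) {            // 1 byte
            out += static_cast<char>(cp);
        } else if (cp < 0x800) {    // 2 bytes
            out += static_cast<char>(0xC0 | (cp >> 6));
            out += static_cast<char>(0x80 | (cp & 0x3F));
        } else if (cp < 0x10000) {  // 3 bytes
            out += static_cast<char>(0xE0 | (cp >> 12));
            out += static_cast<char>(0x80 | ((cp >> 6) & 0x3F));
            out += static_cast<char>(0x80 | (cp & 0x3F));
        } else {                    // 4 bytes
            out += static_cast<char>(0xF0 | (cp >> 18));
            out += static_cast<char>(0x80 | ((cp >> 12) & 0x3F));
            out += static_cast<char>(0x80 | ((cp >> 6) & 0x3F));
            out += static_cast<char>(0x80 | (cp & 0x3F));
        }
    }
    return out;
}
```

For example, `é` (U+00E9) becomes the two bytes `C3 A9`, whereas Windows-1252 stores it as the single byte `E9`.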

---

### Pattern 6: Array/Buffer Conversion

**Goal**: Pass binary data between managed and native code

```cpp
// Managed array → Native buffer
void SendData(array<Byte>^ data) {
    if (data == nullptr || data->Length == 0) return;
    
    // Pin the managed array (prevents GC from moving it)
    pin_ptr<Byte> pinned = &data[0];
    unsigned char* nativePtr = pinned;
    
    m_pNative->sendData(nativePtr, data->Length);
}
// pinned unpins when it goes out of scope, so native code must not keep nativePtr

// Native buffer → Managed array
array<Byte>^ ReceiveData() {
    unsigned char* buffer = nullptr;
    int length = 0;
    
    m_pNative->receiveData(&buffer, &length);
    
    if (!buffer || length <= 0) return nullptr;
    
    array<Byte>^ result = gcnew array<Byte>(length);
    Marshal::Copy(IntPtr(buffer), result, 0, length);
    
    m_pNative->freeBuffer(buffer);  // SDK may require this
    return result;
}
```
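
When the library allocates the buffer, it must be returned to the library's own free function on every exit path, including early returns and exceptions. In native code, one option is a `std::unique_ptr` with a custom deleter. `FakeNative` and `ReceiveCopy` are hypothetical stand-ins for this sketch.

```cpp
#include <cassert>
#include <memory>
#include <vector>

// Hypothetical library that allocates buffers and expects them back
class FakeNative {
public:
    void receiveData(unsigned char** buffer, int* length) {
        *buffer = new unsigned char[3]{1, 2, 3};
        *length = 3;
        ++m_outstanding;
    }
    void freeBuffer(unsigned char* buffer) {
        assert(m_outstanding > 0);
        delete[] buffer;
        --m_outstanding;
    }
    int outstanding() const { return m_outstanding; }

private:
    int m_outstanding = 0;  // Buffers handed out but not yet freed
};

std::vector<unsigned char> ReceiveCopy(FakeNative& native) {
    unsigned char* raw = nullptr;
    int length = 0;
    native.receiveData(&raw, &length);

    // The deleter runs at scope exit, and only if raw is non-null
    auto release = [&native](unsigned char* p) { native.freeBuffer(p); };
    std::unique_ptr<unsigned char, decltype(release)> guard(raw, release);

    if (!raw || length <= 0) return {};
    return std::vector<unsigned char>(raw, raw + length);  // Copy before release
}
```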

---

### Pattern 7: Thread Marshaling (Native Thread → UI Thread)

**Goal**: Fire events safely when native callbacks occur on background threads

```cpp
// In native callback handler
void NativeEventHandler::onVideoFrame(YUVData* frame) {
    ManagedWrapper^ wrapper = m_managed;
    if (wrapper) {
        // Convert frame to managed Bitmap (still on native thread)
        Bitmap^ bitmap = wrapper->ConvertYUVToBitmap(frame);
        
        // Fire event - consumer must marshal to UI thread
        wrapper->FireVideoFrameEvent(bitmap);
    }
}
```

**C# Consumer (WinForms)**:
```csharp
wrapper.VideoFrameReceived += (sender, e) => {
    if (InvokeRequired) {
        BeginInvoke(new Action(() => pictureBox.Image = e.Frame));
    } else {
        pictureBox.Image = e.Frame;
    }
};
```

**C# Consumer (WPF)**:
```csharp
// e.Frame must be a frozen BitmapSource here, not a System.Drawing.Bitmap
wrapper.VideoFrameReceived += (sender, e) => {
    if (!Dispatcher.CheckAccess()) {
        Dispatcher.BeginInvoke(new Action(() => image.Source = e.Frame));
    } else {
        image.Source = e.Frame;
    }
};
```
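
`BeginInvoke` queues one delegate per frame, so a busy UI thread accumulates a backlog. One alternative, sketched here with a hypothetical `LatestFrameSlot`, keeps only the newest frame and notifies the UI once per batch.

```cpp
#include <cassert>
#include <memory>
#include <mutex>
#include <utility>

// Hypothetical single-slot mailbox between the SDK thread and the UI thread
template <typename Frame>
class LatestFrameSlot {
public:
    // SDK thread: store the frame, freeing any frame the UI has not taken yet.
    // Returns true if the slot was empty, meaning the UI needs a notification.
    bool Post(std::unique_ptr<Frame> frame) {
        assert(frame != nullptr);
        std::lock_guard<std::mutex> lock(m_mutex);
        const bool wasEmpty = (m_frame == nullptr);
        m_frame = std::move(frame);
        return wasEmpty;
    }

    // UI thread: take the newest frame (null if none) and empty the slot
    std::unique_ptr<Frame> Take() {
        std::lock_guard<std::mutex> lock(m_mutex);
        return std::move(m_frame);
    }

private:
    std::mutex m_mutex;
    std::unique_ptr<Frame> m_frame;
};
```

The callback would fire the managed event (or call `PostMessage`) only when `Post` returns `true`, and the UI handler would call `Take`.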

---

### Pattern 8: LockBits for Fast Image Manipulation

**Goal**: Convert image formats efficiently (e.g., YUV→RGB)

```cpp
Bitmap^ ConvertYUVToBitmap(unsigned char* yuvData, int width, int height) {
    Bitmap^ bitmap = gcnew Bitmap(width, height, PixelFormat::Format24bppRgb);
    
    // Lock bitmap memory for direct access (100x faster than SetPixel)
    System::Drawing::Rectangle rect(0, 0, width, height);  // Qualified: windows.h declares Rectangle()
    BitmapData^ data = bitmap->LockBits(rect, ImageLockMode::WriteOnly, 
                                         PixelFormat::Format24bppRgb);
    
    unsigned char* rgbPtr = (unsigned char*)data->Scan0.ToPointer();
    int stride = data->Stride;  // May include padding!
    
    // YUV420 to RGB conversion (assumes even dimensions and tightly packed Y, U, V planes)
    for (int y = 0; y < height; y++) {
        for (int x = 0; x < width; x++) {
            int yIndex = y * width + x;
            int uvIndex = (y / 2) * (width / 2) + (x / 2);
            
            int Y = yuvData[yIndex];
            int U = yuvData[width * height + uvIndex];
            int V = yuvData[width * height + (width/2)*(height/2) + uvIndex];
            
            // BT.601 conversion
            int C = Y - 16, D = U - 128, E = V - 128;
            int R = (298*C + 409*E + 128) >> 8;
            int G = (298*C - 100*D - 208*E + 128) >> 8;
            int B = (298*C + 516*D + 128) >> 8;
            
            // Clamp and write BGR (bitmap format)
            unsigned char* pixel = rgbPtr + y * stride + x * 3;
            pixel[0] = (B < 0) ? 0 : (B > 255) ? 255 : B;
            pixel[1] = (G < 0) ? 0 : (G > 255) ? 255 : G;
            pixel[2] = (R < 0) ? 0 : (R > 255) ? 255 : R;
        }
    }
    
    bitmap->UnlockBits(data);
    return bitmap;
}
```
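
The index math above relies on even dimensions. The sketch below computes plane offsets for a packed I420 buffer, assuming the common convention of rounding chroma dimensions up for odd sizes; `I420Layout`, `PackedI420`, and `ChromaIndex` are hypothetical names.

```cpp
#include <cassert>
#include <cstddef>

struct I420Layout {  // Hypothetical description of a packed Y, U, V buffer
    std::size_t chromaWidth, chromaHeight;
    std::size_t uOffset, vOffset, totalSize;
};

inline I420Layout PackedI420(std::size_t width, std::size_t height) {
    assert(width > 0 && height > 0);
    // Assumption: odd sizes round up so the last row and column have chroma
    const std::size_t cw = (width + 1) / 2;
    const std::size_t ch = (height + 1) / 2;
    const std::size_t luma = width * height;
    const std::size_t chroma = cw * ch;
    return {cw, ch, luma, luma + chroma, luma + 2 * chroma};
}

// Offset within the U or V plane for pixel (x, y); one sample covers a 2x2 block
inline std::size_t ChromaIndex(std::size_t x, std::size_t y, std::size_t chromaStride) {
    return (y / 2) * chromaStride + x / 2;
}
```

A 640x360 frame needs 345,600 bytes (1.5 per pixel). When the source reports per-plane strides, pass those to `ChromaIndex` instead of `chromaWidth`.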

---

### Complete Wrapper Checklist

When wrapping any native C++ library, check each item:

```
[ ] Project: C++/CLI Class Library with /clr enabled
[ ] Headers: Native includes in .cpp only, void* in .h
[ ] Lifecycle: Destructor (~) + Finalizer (!) pattern
[ ] Callbacks: gcroot<T^> in native handler classes
[ ] Strings: marshal_as<std::wstring> or gcnew String()
[ ] Arrays: pin_ptr for managed→native, Marshal::Copy for native→managed
[ ] Threading: Document which thread callbacks fire on
[ ] Cleanup: Stop callbacks, then delete native objects in reverse order of creation
[ ] Events: C# events for callbacks, document threading requirements
```

---

### Common Wrapper Errors

| Error | Cause | Fix |
|-------|-------|-----|
| `LNK2020: unresolved token` | Missing native .lib | Add to Linker → Input → Additional Dependencies |
| `C3767: candidate function not accessible` | Exposing native types in public API | Use void* or wrap in managed class |
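| `AccessViolationException` in callback | Raw pointer to managed memory that the GC moved or collected, or handler deleted while still registered | Use `gcroot<T^>` (or `pin_ptr` for buffers); unregister the handler before deleting it |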
| `ObjectDisposedException` | Using wrapper after Dispose | Check m_disposed flag |
| `BadImageFormatException` | x86/x64 mismatch | Match Platform Target to native SDK |

---

## Production Quality Review

This section provides a detailed assessment of each sample against production standards.

### Overall Assessment Summary

| Sample | Quality | Issues | Production Ready |
|--------|---------|--------|------------------|
| **Win32** | Good | 4 (1 medium, 3 low) | Yes (with fixes) |
| **C++/CLI Wrapper** | Good | 4 (3 medium, 1 low) | Yes (with fixes) |
| **WinForms** | Good | 3 (1 medium, 1 low, 1 info) | Yes (with fixes) |
| **WPF** | Good | 4 minor | Yes (with fixes) |

---

### Win32 Sample (ZoomVideoSDK.Win32)

#### What's Good

| Check | Status | Notes |
|-------|--------|-------|
| All 80+ delegate callbacks | ✅ | Lines 17-358 in ZoomSDKManager.cpp |
| Null checks on SDK pointers | ✅ | Consistent throughout |
| Exception handling | ✅ | try/catch blocks on all SDK calls |
| Cleanup sequence | ✅ | leave → removeListener → cleanup → destroy |
| Canvas API usage | ✅ | `startVideoCanvasPreview`, `subscribeWithView` |
| Device enumeration | ✅ | Proper SDK interfaces |
| UTF-8 string conversion | ✅ | WideCharToMultiByte used correctly |

#### Issues Found

| Severity | Issue | Location | Recommendation |
|----------|-------|----------|----------------|
| ⚠️ Medium | `audioOption.connect = true` during join | Line 489 | Set to `false`, call `startAudio()` in `onSessionJoin` callback |
| ⚠️ Low | Global pointer without thread safety | Line 22 main.cpp | Use mutex or make thread-local |
| ⚠️ Low | Arbitrary `Sleep(100)` after init | Lines 366-367 | Use callback-based readiness check |
| ⚠️ Low | No WM_DESTROY handler | main.cpp | Add cleanup in WM_DESTROY |

#### Recommended Fix: Audio Connection

```cpp
// BEFORE (current - problematic)
sessionContext.audioOption.connect = true;  // May miss audio callbacks

// AFTER (recommended)
sessionContext.audioOption.connect = false;

// Then in onSessionJoin callback:
void CustomZoomDelegate::onSessionJoin() {
    if (m_pManager) {
        // Now safe to connect audio
        IZoomVideoSDKAudioHelper* audioHelper = m_pManager->GetSDK()->getAudioHelper();
        if (audioHelper) audioHelper->startAudio();
    }
}
```
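
Both the audio fix and the `Sleep(100)` recommendation come down to deferring work until a callback signals readiness. This is a minimal non-blocking sketch with a hypothetical `ReadyGate`, assuming all calls happen on one thread (add a mutex otherwise).

```cpp
#include <cassert>
#include <functional>
#include <utility>
#include <vector>

// Hypothetical helper: holds actions until a callback marks the session ready
class ReadyGate {
public:
    // Runs immediately if ready, otherwise queues the action
    void RunWhenReady(std::function<void()> action) {
        assert(action);
        if (m_ready) {
            action();
        } else {
            m_pending.push_back(std::move(action));
        }
    }

    // Call from the readiness callback (for example onSessionJoin)
    void SignalReady() {
        m_ready = true;
        auto pending = std::move(m_pending);  // Detach the queue before running it
        m_pending.clear();
        for (auto& action : pending) action();
    }

    // Call when the session ends so later actions are queued again
    void Reset() { m_ready = false; }

private:
    bool m_ready = false;
    std::vector<std::function<void()>> m_pending;
};
```

Queuing avoids blocking the UI thread, which would stall any callback that is delivered through the message loop.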

---

### C++/CLI Wrapper (ZoomVideoSDK.Wrapper)

#### What's Good

| Check | Status | Notes |
|-------|--------|-------|
| gcroot<T^> usage | ✅ | Lines 25, 40-41, 57 - prevents GC collection |
| Finalizer + Destructor pattern | ✅ | Lines 245-254 - proper C++/CLI cleanup |
| LockBits for YUV conversion | ✅ | Lines 831-880 - 100x faster than SetPixel |
| All 80+ delegate callbacks | ✅ | SimpleNativeHandler implements all |
| Error handling | ✅ | Status messages for all operations |
| Video preview cleanup | ✅ | StopVideoPreview cleans up handler |

#### Issues Found

| Severity | Issue | Location | Recommendation |
|----------|-------|----------|----------------|
| ⚠️ Medium | `audioOption.connect = true` | Line 343 | Same fix as Win32 |
| ⚠️ Medium | `unSubscribe(nullptr)` | Line 987 | Pass actual delegate used for subscription |
| ⚠️ Medium | RemoteVideoHandler memory leak | Line 947 | Store handler, delete in UnsubscribeFromUserVideo |
| ⚠️ Low | Simplified stride calculation | Lines 1162, 1212 | Use `data->GetYStride()`, `GetUStride()`, `GetVStride()` |

#### Recommended Fix: Handler Memory Leak

```cpp
// ZoomSDKManager.h - Add member to track handlers
private:
    std::map<String^, RemoteVideoHandler*> m_remoteHandlers;

// In SubscribeToUserVideo
RemoteVideoHandler* remoteHandler = new RemoteVideoHandler(this, userId);
m_remoteHandlers[userId] = remoteHandler;  // Store for later cleanup

// In UnsubscribeFromUserVideo
if (m_remoteHandlers.ContainsKey(userId)) {
    RemoteVideoHandler* handler = m_remoteHandlers[userId];
    videoPipe->unSubscribe(handler);  // Pass actual handler
    delete handler;
    m_remoteHandlers.Remove(userId);
}
```
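
An alternative is to keep ownership on the native side so handlers are freed automatically, including when the same user is subscribed twice. A minimal sketch, assuming user IDs are marshaled to `std::wstring`; `HandlerRegistry` is a hypothetical class, and the `unsubscribe` callback stands in for the call to `unSubscribe` on that user's pipe.

```cpp
#include <functional>
#include <map>
#include <memory>
#include <string>
#include <utility>

// Hypothetical native owner for per-user video handlers.
template <typename Handler>
class HandlerRegistry {
public:
    using Unsubscribe = std::function<void(const std::wstring&, Handler*)>;

    explicit HandlerRegistry(Unsubscribe unsubscribe)
        : m_unsubscribe(std::move(unsubscribe)) {}

    ~HandlerRegistry() { Clear(); }

    // Takes ownership and returns the raw pointer to pass to the SDK.
    Handler* Add(const std::wstring& userId, std::unique_ptr<Handler> handler) {
        Remove(userId);  // Release any previous handler for this user
        Handler* raw = handler.get();
        m_handlers.emplace(userId, std::move(handler));
        return raw;
    }

    // Unsubscribes first, then deletes the handler.
    bool Remove(const std::wstring& userId) {
        auto it = m_handlers.find(userId);
        if (it == m_handlers.end()) return false;
        m_unsubscribe(it->first, it->second.get());
        m_handlers.erase(it);
        return true;
    }

    void Clear() {
        for (auto& entry : m_handlers) {
            m_unsubscribe(entry.first, entry.second.get());
        }
        m_handlers.clear();
    }

private:
    Unsubscribe m_unsubscribe;
    std::map<std::wstring, std::unique_ptr<Handler>> m_handlers;
};
```

A `ref class` cannot contain a native class by value, so the wrapper would hold a `HandlerRegistry` pointer and delete it in its finalizer.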

---

### WinForms Sample (ZoomVideoSDK.WinForms)

#### What's Good

| Check | Status | Notes |
|-------|--------|-------|
| Thread marshaling | ✅ | `InvokeRequired` + `BeginInvoke` throughout |
| Frame rate throttling | ✅ | 30 fps limit prevents UI overload |
| Bitmap disposal | ✅ | `.Image?.Dispose()` before assignment |
| Form closing cleanup | ✅ | `LeaveSession` + `Cleanup` in `OnFormClosing` |
| JWT token decoder | ✅ | Proper URL-safe Base64 handling |
| Exception handling | ✅ | All operations wrapped in try/catch |
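
JWT segments use URL-safe Base64 without padding, so they need normalizing before a standard Base64 decoder accepts them. The sketch below shows that step only; both function names are hypothetical, it is not the sample's decoder, and the same logic ports directly to C#.

```cpp
#include <algorithm>
#include <stdexcept>
#include <string>

// Hypothetical helper: returns the payload (middle) segment of a JWT.
std::string JwtPayloadSegment(const std::string& token) {
    const auto first = token.find('.');
    const auto second =
        first == std::string::npos ? first : token.find('.', first + 1);
    if (second == std::string::npos) {
        throw std::invalid_argument("token must have three segments");
    }
    return token.substr(first + 1, second - first - 1);
}

// Hypothetical helper: converts base64url text to padded standard Base64.
std::string Base64UrlToBase64(std::string text) {
    if (text.size() % 4 == 1) {
        throw std::invalid_argument("invalid base64url length");
    }
    std::replace(text.begin(), text.end(), '-', '+');
    std::replace(text.begin(), text.end(), '_', '/');
    while (text.size() % 4 != 0) {
        text.push_back('=');  // Restore the padding that JWT omits
    }
    return text;
}
```

Decoding the payload only reads the claims; it does not verify the token's signature.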

#### Issues Found

| Severity | Issue | Location | Recommendation |
|----------|-------|----------|----------------|
| ⚠️ Medium | Missing `IDisposable` pattern | ZoomSDKInterop.cs | Implement `IDisposable` and add a `~ZoomSDKInterop()` finalizer |
| ⚠️ Low | Missing null check after `Cleanup` | Lines 468-469 | Check `_sdkManager != null` before accessing events |
| ⚠️ Info | Duplicate YUV conversion | Lines 369-443 | Remove - the wrapper already handles this |

#### Recommended Fix: IDisposable

```csharp
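// ZoomSDKInterop.cs
using System;

public class ZoomSDKInterop : IDisposable
{
    private bool _disposed = false;
    
    // Finalizer: runs only if Dispose() was never called
    ~ZoomSDKInterop()
    {
        Dispose(false);
    }
    
    public void Dispose()
    {
        Dispose(true);
        GC.SuppressFinalize(this);  // Cleanup is done, so skip the finalizer
    }
    
    protected virtual void Dispose(bool disposing)
    {
        if (!_disposed)
        {
            // Touch managed objects only on an explicit Dispose() call;
            // during finalization they may already be finalized.
            if (disposing)
            {
                Cleanup();  // Existing method on ZoomSDKInterop
            }
            _disposed = true;
        }
    }
}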
```

---

### WPF Sample (ZoomVideoSDK.WPF)

#### What's Good

| Check | Status | Notes |
|-------|--------|-------|
| `Dispatcher` thread safety | ✅ | `CheckAccess()` + `BeginInvoke` |
| `BitmapImage.Freeze()` | ✅ | Frozen bitmaps can be shared across threads |
| Frame rate throttling | ✅ | 30 fps limit |
| Window close cleanup | ✅ | `LeaveSession` + `Cleanup` in `OnClosed` |
| `BitmapCacheOption.OnLoad` | ✅ | Image is fully loaded, so the stream can be closed |
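
Both managed samples cap rendering at 30 fps. One way to express such a cap is to drop any frame that arrives sooner than the minimum interval after the last rendered one. This is a minimal sketch with a hypothetical `FrameThrottle` class, not the samples' code, and it assumes one instance per video stream, called from a single thread.

```cpp
#include <chrono>

// Hypothetical per-stream throttle; not thread-safe.
class FrameThrottle {
public:
    using Clock = std::chrono::steady_clock;

    explicit FrameThrottle(int maxFps)
        : m_interval(std::chrono::duration_cast<Clock::duration>(
                         std::chrono::seconds(1)) / maxFps) {}

    // Returns true if the frame should be converted and rendered.
    bool ShouldRender(Clock::time_point now) {
        if (m_hasRendered && now - m_last < m_interval) {
            return false;  // Too soon after the last rendered frame
        }
        m_last = now;
        m_hasRendered = true;
        return true;
    }

private:
    Clock::duration m_interval;
    Clock::time_point m_last{};
    bool m_hasRendered = false;
};
```

Checking `ShouldRender(FrameThrottle::Clock::now())` before the YUV conversion also saves the conversion cost of dropped frames. If the source already runs at about 30 fps, timing jitter can cause extra drops, so a slightly higher cap may look smoother.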

#### Issues Found

| Severity | Issue | Location | Recommendation |
|----------|-------|----------|----------------|
| ⚠️ Medium | `MemoryStream` PNG conversion | Lines 384-395 | Use `Imaging.CreateBitmapSourceFromHBitmap` to skip the PNG encode/decode step |
| ⚠️ Medium | Missing `IDisposable` | ZoomSDKInterop.cs | Same fix as WinForms |
| ⚠️ Low | Duplicate YUV conversion | Lines 406-480 | Remove - the wrapper already handles this |
| ⚠️ Info | `WriteableBitmap` error bitmap draws no text | Lines 493-527 | Consider drawing the text with `DrawingContext` |

#### Recommended Fix: Faster Bitmap Conversion

```csharp
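// Required at the top of the file:
//   using System;
//   using System.Drawing;
//   using System.Runtime.InteropServices;
//   using System.Windows;
//   using System.Windows.Media.Imaging;

// Faster alternative to MemoryStream PNG encoding
[DllImport("gdi32.dll")]
private static extern bool DeleteObject(IntPtr hObject);

private BitmapSource ConvertBitmapToBitmapSource(Bitmap bitmap)
{
    if (bitmap == null) return null;
    
    IntPtr hBitmap = bitmap.GetHbitmap();  // Allocates a GDI handle the caller must free
    try
    {
        var source = System.Windows.Interop.Imaging.CreateBitmapSourceFromHBitmap(
            hBitmap,
            IntPtr.Zero,
            Int32Rect.Empty,
            BitmapSizeOptions.FromEmptyOptions());
        source.Freeze();  // Allows use from the UI thread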
        return source;
    }
    finally
    {
        DeleteObject(hBitmap);  // Prevent GDI handle leak
    }
}
```

---

### Cross-Sample Issues

These concerns span multiple samples:

#### 1. Audio Connection Timing

**Affected:** Win32, C++/CLI Wrapper

```cpp
// Current (all samples)
sessionContext.audioOption.connect = true;

// Recommended per Zoom docs
sessionContext.audioOption.connect = false;
// Then call startAudio() in onSessionJoin callback
```

**Why:** With `connect = true`, audio may connect during the join, before the session is fully established, so early audio callbacks can be missed.

#### 2. Video Subscription Timing

**Pattern followed correctly:** All samples wait for `onUserJoin` or `onUserVideoStatusChanged` before subscribing to video.
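
Because both callbacks can report the same user, it helps to route them through one method that tracks who is already subscribed. A minimal sketch, assuming each callback can supply a user ID and a video on/off flag; `VideoSubscriptions` and its two callbacks are hypothetical stand-ins for the SDK calls.

```cpp
#include <functional>
#include <set>
#include <string>
#include <utility>

// Hypothetical tracker that prevents duplicate subscriptions.
class VideoSubscriptions {
public:
    using Subscribe = std::function<bool(const std::string&)>;
    using Unsubscribe = std::function<void(const std::string&)>;

    VideoSubscriptions(Subscribe subscribe, Unsubscribe unsubscribe)
        : m_subscribe(std::move(subscribe)),
          m_unsubscribe(std::move(unsubscribe)) {}

    // Call from onUserJoin and onUserVideoStatusChanged.
    void OnVideoStatus(const std::string& userId, bool videoOn) {
        const bool subscribed = m_active.count(userId) > 0;
        if (videoOn && !subscribed) {
            // Record only on success, so a later callback can retry.
            if (m_subscribe(userId)) m_active.insert(userId);
        } else if (!videoOn && subscribed) {
            m_unsubscribe(userId);
            m_active.erase(userId);
        }
    }

private:
    Subscribe m_subscribe;
    Unsubscribe m_unsubscribe;
    std::set<std::string> m_active;
};
```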

#### 3. Resource Cleanup

**Pattern followed correctly:** All samples implement cleanup in form/window closing handlers.
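
Shutdown can be triggered from more than one place, so it helps to make it run once and in a fixed order. A minimal sketch with a hypothetical `SessionShutdown` class; the two callbacks stand in for `LeaveSession` and `Cleanup`, called in that order.

```cpp
#include <atomic>
#include <functional>
#include <utility>

// Hypothetical guard: leave first, then clean up, exactly once.
class SessionShutdown {
public:
    SessionShutdown(std::function<void()> leave, std::function<void()> cleanup)
        : m_leave(std::move(leave)), m_cleanup(std::move(cleanup)) {}

    ~SessionShutdown() { Run(); }  // Fallback if no close handler called Run()

    SessionShutdown(const SessionShutdown&) = delete;
    SessionShutdown& operator=(const SessionShutdown&) = delete;

    void Run() {
        if (m_done.exchange(true)) return;  // Later calls do nothing
        m_leave();
        m_cleanup();
    }

private:
    std::function<void()> m_leave;
    std::function<void()> m_cleanup;
    std::atomic<bool> m_done{false};
};
```

In the Win32 sample, `Run()` would be called from a `WM_DESTROY` case added to the dialog procedure.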

---

### Production Checklist

Use this checklist before deploying:

```
[ ] Audio: Set audioOption.connect = false, call startAudio() in onSessionJoin
[ ] Video: Subscribe only after onUserJoin/onUserVideoStatusChanged
[ ] Memory: Track and clean up all native handlers
[ ] Threading: Marshal all UI updates to the main thread
[ ] Disposal: Implement IDisposable with a destructor/finalizer
[ ] Frame Rate: Throttle video to 30 fps to keep the UI responsive
[ ] Error Handling: Wrap all SDK calls in try/catch
[ ] Cleanup: Call LeaveSession before Cleanup on app close
```
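
For the threading item, WinForms and WPF provide `BeginInvoke`, while native Win32 code needs its own equivalent. A minimal sketch with a hypothetical `UiQueue` class; the `wake` callback is assumed to notify the UI thread, for example by calling `PostMessage` with a custom message.

```cpp
#include <cstddef>
#include <functional>
#include <mutex>
#include <utility>
#include <vector>

// Hypothetical queue for handing work to the UI thread.
class UiQueue {
public:
    explicit UiQueue(std::function<void()> wake) : m_wake(std::move(wake)) {}

    // Callable from any thread.
    void Post(std::function<void()> task) {
        {
            std::lock_guard<std::mutex> lock(m_mutex);
            m_tasks.push_back(std::move(task));
        }
        m_wake();  // Assumption: signals the UI thread to call Drain()
    }

    // Call on the UI thread only. Returns the number of tasks run.
    std::size_t Drain() {
        std::vector<std::function<void()>> tasks;
        {
            std::lock_guard<std::mutex> lock(m_mutex);
            tasks.swap(m_tasks);
        }
        for (auto& task : tasks) {
            task();  // Runs outside the lock, so tasks may call Post()
        }
        return tasks.size();
    }

private:
    std::function<void()> m_wake;
    std::mutex m_mutex;
    std::vector<std::function<void()>> m_tasks;
};
```

The window procedure would call `Drain()` when it receives the custom message.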

---

## Related Documentation

- [SDK Architecture Pattern](../../concepts/sdk-architecture-pattern.md)
- [Video Rendering](../video-rendering.md)
- [Screen Share Subscription](../screen-share-subscription.md)
- [Delegate Methods](../../references/delegate-methods.md)

## Sample Locations

All samples are in:

```
C:\tempsdk\videosdk-windows-dotnet-desktop-framework-quickstart\
├── ZoomVideoSDK.Win32\      # Native Win32 + Canvas API
├── ZoomVideoSDK.Wrapper\    # C++/CLI Bridge (shared)
├── ZoomVideoSDK.WinForms\   # C# WinForms + Raw Data
└── ZoomVideoSDK.WPF\        # C# WPF + BitmapSource
```
