# Raw Audio Capture

Complete working code for capturing raw PCM audio from sessions.

**Official Sample**: `VSDK_getRawAudio` in [videosdk-windows-rawdata-sample](https://github.com/zoom/videosdk-windows-rawdata-sample)

---

## Overview

The SDK provides two modes for capturing participant audio:
- **Mixed Audio**: All participants combined into a single stream
- **Per-User Audio**: A separate stream for each participant

```
┌────────────────────────────────────────────────────────────────────┐
│                         AUDIO CAPTURE FLOW                         │
├────────────────────────────────────────────────────────────────────┤
│  IZoomVideoSDKDelegate                                             │
│  ├── onMixedAudioRawDataReceived(AudioRawData*)        [Combined]  │
│  └── onOneWayAudioRawDataReceived(AudioRawData*, user) [Per-user]  │
└────────────────────────────────────────────────────────────────────┘
```

---

## Audio Format

| Property | Value |
|----------|-------|
| Format | PCM (uncompressed) |
| Sample Rate | Usually 32000 Hz (confirm with `GetSampleRate()`) |
| Bit Depth | 16-bit signed |
| Channels | Mono (1) or Stereo (2) |
| Byte Order | Little-endian |

**Buffer size per callback**: Varies, typically 640-1280 bytes (20-40ms of audio)
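
The duration of a buffer follows from its byte length, sample rate, and channel count. A minimal sketch, assuming the 16-bit format in the table; `BufferDurationMs` is a hypothetical helper, not an SDK function:

```cpp
// 16-bit PCM uses two bytes per sample per channel
constexpr unsigned int kBytesPerSample = 2;

// Hypothetical helper: milliseconds of audio held in a PCM buffer
double BufferDurationMs(unsigned int lengthBytes,
                        unsigned int sampleRate,
                        unsigned int channels) {
    // Avoid dividing by zero before the format is known
    if (sampleRate == 0 || channels == 0) return 0.0;

    const double bytesPerSecond =
        static_cast<double>(sampleRate) * channels * kBytesPerSample;
    return 1000.0 * lengthBytes / bytesPerSecond;
}
```

At 32000 Hz mono the stream is 64000 bytes per second, so `BufferDurationMs(6400, 32000, 1)` returns `100.0`.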

---

## Complete Working Code

### AudioCapture.h

```cpp
#pragma once
#include <windows.h>
#include <fstream>
#include <mutex>
#include "zoom_video_sdk_delegate_interface.h"

USING_ZOOM_VIDEO_SDK_NAMESPACE

class AudioCapture {
public:
    AudioCapture(const std::string& outputPath);
    ~AudioCapture();
    
    // Called from delegate
    void OnMixedAudio(AudioRawData* data);
    void OnUserAudio(AudioRawData* data, IZoomVideoSDKUser* user);
    
    // Statistics
    int GetSampleCount() const { return m_sampleCount; }
    
private:
    std::ofstream m_outputFile;
    std::mutex m_mutex;
    int m_sampleCount;
    int m_sampleRate;
    int m_channels;
};
```

### AudioCapture.cpp

```cpp
#include "AudioCapture.h"
#include <iostream>

AudioCapture::AudioCapture(const std::string& outputPath)
    : m_sampleCount(0)
    , m_sampleRate(0)
    , m_channels(0) {
    
    m_outputFile.open(outputPath, std::ios::binary);
    if (!m_outputFile.is_open()) {
        std::cerr << "Failed to open: " << outputPath << std::endl;
    }
}

AudioCapture::~AudioCapture() {
    std::lock_guard<std::mutex> lock(m_mutex);
    if (m_outputFile.is_open()) {
        m_outputFile.close();
    }
    std::cout << "Captured " << m_sampleCount << " audio samples" << std::endl;
    std::cout << "Sample rate: " << m_sampleRate << " Hz" << std::endl;
    std::cout << "Channels: " << m_channels << std::endl;
}

void AudioCapture::OnMixedAudio(AudioRawData* data) {
    if (!data) return;
    
    std::lock_guard<std::mutex> lock(m_mutex);
    
    // Get audio properties
    char* buffer = data->GetBuffer();
    unsigned int length = data->GetBufferLen();
    unsigned int sampleRate = data->GetSampleRate();
    unsigned int channels = data->GetChannelNum();
    
    // Log format on first callback
    if (m_sampleCount == 0) {
        std::cout << "Audio format: " << sampleRate << " Hz, " 
                  << channels << " channel(s)" << std::endl;
        m_sampleRate = sampleRate;
        m_channels = channels;
    }
    
    // Write PCM data
    if (m_outputFile.is_open() && buffer && length > 0) {
        m_outputFile.write(buffer, length);
    }
    
    m_sampleCount++;
    
    // Log progress
    if (m_sampleCount % 500 == 0) {
        std::cout << "Audio samples: " << m_sampleCount << std::endl;
    }
}

void AudioCapture::OnUserAudio(AudioRawData* data, IZoomVideoSDKUser* user) {
    if (!data || !user) return;
    
    // Process per-user audio
    // Could write to separate files per user
    std::wcout << L"Audio from: " << user->getUserName() << std::endl;
}
```

### Using in Delegate

```cpp
class MyDelegate : public IZoomVideoSDKDelegate {
private:
    AudioCapture* m_audioCapture;
    
public:
    MyDelegate() {
        m_audioCapture = new AudioCapture("audio.pcm");
    }
    
    ~MyDelegate() {
        delete m_audioCapture;
    }
    
    // Mixed audio from all participants
    void onMixedAudioRawDataReceived(AudioRawData* data) override {
        m_audioCapture->OnMixedAudio(data);
    }
    
    // Audio from specific user
    void onOneWayAudioRawDataReceived(AudioRawData* data,
                                       IZoomVideoSDKUser* user) override {
        m_audioCapture->OnUserAudio(data, user);
    }
    
    // Shared audio (from screen share with audio)
    void onSharedAudioRawDataReceived(AudioRawData* data) override {
        // Handle shared audio separately if needed
    }
    
    // ... other callbacks
};
```

---

## Playing Raw PCM Audio

### FFplay

```cmd
ffplay -f s16le -ar 32000 -ac 1 audio.pcm
```

### Convert to WAV

```cmd
ffmpeg -f s16le -ar 32000 -ac 1 -i audio.pcm output.wav
```
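
To skip the FFmpeg step, the application can write a standard 44-byte RIFF/WAVE header ahead of the PCM bytes. A minimal sketch, assuming 16-bit samples and less than 4 GB of data; `MakeWavHeader` and its two helpers are hypothetical, not SDK functions:

```cpp
#include <cstdint>
#include <vector>

// Hypothetical helper: append the low byteCount bytes of value, little-endian
static void AppendLE(std::vector<std::uint8_t>& out, std::uint32_t value, int byteCount) {
    for (int i = 0; i < byteCount; ++i) {
        out.push_back(static_cast<std::uint8_t>((value >> (8 * i)) & 0xFF));
    }
}

// Hypothetical helper: append a four-character chunk tag
static void AppendTag(std::vector<std::uint8_t>& out, const char* tag) {
    out.insert(out.end(), tag, tag + 4);
}

// Hypothetical helper: build a 44-byte header for 16-bit PCM (assumed bit depth)
std::vector<std::uint8_t> MakeWavHeader(std::uint32_t sampleRate,
                                        std::uint32_t channels,
                                        std::uint32_t dataBytes) {
    const std::uint32_t bitsPerSample = 16;
    const std::uint32_t blockAlign = channels * bitsPerSample / 8;

    std::vector<std::uint8_t> header;
    AppendTag(header, "RIFF");
    AppendLE(header, 36 + dataBytes, 4);           // File size minus 8 bytes
    AppendTag(header, "WAVE");
    AppendTag(header, "fmt ");
    AppendLE(header, 16, 4);                       // fmt chunk size
    AppendLE(header, 1, 2);                        // Format code 1 = PCM
    AppendLE(header, channels, 2);
    AppendLE(header, sampleRate, 4);
    AppendLE(header, sampleRate * blockAlign, 4);  // Bytes per second
    AppendLE(header, blockAlign, 2);               // Bytes per sample frame
    AppendLE(header, bitsPerSample, 2);
    AppendTag(header, "data");
    AppendLE(header, dataBytes, 4);
    return header;
}
```

The data size is unknown until capture ends, so one option is to write a placeholder header first, then seek back and overwrite it before closing the file.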

### FFmpeg Flags

| Flag | Description |
|------|-------------|
| `-f s16le` | Signed 16-bit little-endian PCM |
| `-ar 32000` | Sample rate of 32000 Hz (must match `GetSampleRate()`) |
| `-ac 1` | Mono (use `-ac 2` for stereo) |

---

## AudioRawData Methods

| Method | Returns | Description |
|--------|---------|-------------|
| `GetBuffer()` | `char*` | PCM sample buffer |
| `GetBufferLen()` | `unsigned int` | Buffer size in bytes |
| `GetSampleRate()` | `unsigned int` | Sample rate (usually 32000) |
| `GetChannelNum()` | `unsigned int` | 1 = mono, 2 = stereo |
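
`GetBuffer()` returns raw bytes, so code that inspects amplitudes has to combine each byte pair into a signed sample. A minimal sketch, assuming the 16-bit little-endian format listed under Audio Format; `DecodePcm16` is a hypothetical helper, not an SDK function:

```cpp
#include <cstddef>
#include <cstdint>
#include <vector>

// Hypothetical helper: copy little-endian 16-bit PCM bytes into signed samples
std::vector<std::int16_t> DecodePcm16(const char* buffer, unsigned int lengthBytes) {
    std::vector<std::int16_t> samples;
    if (!buffer) return samples;

    const std::size_t count = lengthBytes / 2;  // A trailing odd byte is ignored
    samples.reserve(count);
    for (std::size_t i = 0; i < count; ++i) {
        // Cast through unsigned char so negative chars do not sign-extend
        const int lo = static_cast<unsigned char>(buffer[2 * i]);
        const int hi = static_cast<unsigned char>(buffer[2 * i + 1]);
        int value = lo | (hi << 8);
        if (value >= 0x8000) value -= 0x10000;  // Map to the signed range
        samples.push_back(static_cast<std::int16_t>(value));
    }
    return samples;
}
```

Inside a callback this would be called as `DecodePcm16(data->GetBuffer(), data->GetBufferLen())`. The result is a copy, so it does not depend on the lifetime of the SDK's buffer.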

---

## Audio Callback Types

### onMixedAudioRawDataReceived

Combined audio from all participants:

```cpp
void onMixedAudioRawDataReceived(AudioRawData* data) override {
    // All participants mixed together
    // Best for recording the entire session
}
```

### onOneWayAudioRawDataReceived

Per-user audio (requires special setup):

```cpp
void onOneWayAudioRawDataReceived(AudioRawData* data,
                                   IZoomVideoSDKUser* user) override {
    // Audio from specific user
    // Best for transcription per speaker
}
```
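
For per-speaker processing, each user's bytes need to be kept apart. A minimal sketch, assuming speakers are identified by a wide-string key and that another thread drains the audio; `PerSpeakerBuffer` is a hypothetical class, not part of the SDK:

```cpp
#include <map>
#include <mutex>
#include <string>
#include <utility>
#include <vector>

// Hypothetical class: accumulates PCM bytes separately for each speaker
class PerSpeakerBuffer {
public:
    // Copy one callback's bytes onto the end of this speaker's buffer
    void Append(const std::wstring& speakerKey, const char* buffer, unsigned int length) {
        if (!buffer || length == 0) return;
        std::lock_guard<std::mutex> lock(m_mutex);
        std::vector<char>& pcm = m_buffers[speakerKey];
        pcm.insert(pcm.end(), buffer, buffer + length);
    }

    // Remove and return everything buffered for this speaker
    std::vector<char> Take(const std::wstring& speakerKey) {
        std::lock_guard<std::mutex> lock(m_mutex);
        auto it = m_buffers.find(speakerKey);
        if (it == m_buffers.end()) return {};
        std::vector<char> pcm = std::move(it->second);
        m_buffers.erase(it);
        return pcm;
    }

private:
    std::mutex m_mutex;
    std::map<std::wstring, std::vector<char>> m_buffers;
};
```

`getUserName()` can serve as the key for a quick test, but two participants may share a display name, so a unique identifier is safer. Call `Take` regularly so the buffers do not grow for the whole session.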

### onSharedAudioRawDataReceived

Audio from screen share:

```cpp
void onSharedAudioRawDataReceived(AudioRawData* data) override {
    // Audio from shared content
    // Separate from participant audio
}
```

---

## Common Issues

### No Audio Callbacks

**Cause**: Audio not connected

**Fix**: Connect audio in `onSessionJoin`:
```cpp
void onSessionJoin() override {
    sdk->getAudioHelper()->startAudio();
}
```

### Wrong Sample Rate in FFmpeg

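**Cause**: Assuming 44100 Hz instead of 32000 Hz, which plays the audio about 1.38x too fast and raises its pitch

**Fix**: Use the rate reported by `GetSampleRate()` (usually 32000):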
```cmd
REM Use 32000, not 44100
ffplay -ar 32000 ...
```
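
Raw PCM has no header, so one way to avoid a mismatch is to print the playback command from the values the SDK reported. A minimal sketch, assuming a path without spaces; `BuildFfplayCommand` is a hypothetical helper that reuses the flags from the FFplay example:

```cpp
#include <string>

// Hypothetical helper: build a playback command matching the captured format.
// Assumes path contains no spaces or shell metacharacters.
std::string BuildFfplayCommand(unsigned int sampleRate,
                               unsigned int channels,
                               const std::string& path) {
    return "ffplay -f s16le -ar " + std::to_string(sampleRate) +
           " -ac " + std::to_string(channels) + " " + path;
}
```

`BuildFfplayCommand(32000, 1, "audio.pcm")` returns `ffplay -f s16le -ar 32000 -ac 1 audio.pcm`.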

### Audio is Silent

**Cause**: No one is speaking or all muted

**Fix**: Check `onUserAudioStatusChanged` for mute status
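
Checking the peak amplitude of each buffer helps tell silent input apart from a playback problem. A minimal sketch, assuming a little-endian host; `IsSilent` is a hypothetical helper and the default threshold of 100 is an arbitrary starting value to tune:

```cpp
#include <cstdint>
#include <cstdlib>
#include <cstring>

// Hypothetical helper: true if no 16-bit sample exceeds the threshold.
// Assumptions: little-endian host; threshold of 100 is an arbitrary default.
bool IsSilent(const char* buffer, unsigned int lengthBytes, int threshold = 100) {
    if (!buffer) return true;

    for (unsigned int i = 0; i + 1 < lengthBytes; i += 2) {
        std::int16_t sample;
        std::memcpy(&sample, buffer + i, sizeof(sample));  // Safe for unaligned data
        // Widen to int so the magnitude of -32768 does not overflow
        if (std::abs(static_cast<int>(sample)) > threshold) return false;
    }
    return true;
}
```

If `IsSilent` keeps returning `true` while someone is speaking, look at mute state or the microphone rather than the FFmpeg flags.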

---

## Related Documentation

- [Raw Video Capture](raw-video-capture.md) - Video frame capture
- [Send Raw Audio](send-raw-audio.md) - Audio injection
- [Delegate Methods](../references/delegate-methods.md) - All callbacks
- [API Reference](../references/windows-reference.md) - AudioRawData methods
