# Raw Video Capture

Complete working code for capturing raw YUV420 video frames for custom processing.

## Overview

Use the Raw Data Pipe when you need frame-level access for:
- AI/ML video processing
- Custom video effects
- Recording to custom formats
- Video compositing

```
┌─────────────────────────────────────────────────────────────────┐
│                    RAW DATA FLOW                                │
├─────────────────────────────────────────────────────────────────┤
│  GetVideoPipe() → subscribe(resolution, delegate)               │
│       ↓                                                         │
│  onRawDataFrameReceived(YUVRawDataI420*)                        │
│       ↓                                                         │
│  Process: GetYBuffer(), GetUBuffer(), GetVBuffer()              │
└─────────────────────────────────────────────────────────────────┘
```

---

## YUV420 Format Explained

### Memory Layout (I420 Planar)

```
┌─────────────────────────────────────────┐
│  Y Plane (Luminance/Brightness)         │  width × height bytes
│  Full resolution                        │
├─────────────────────────────────────────┤
│  U Plane (Blue-difference Chrominance)  │  (width/2) × (height/2) bytes
│  Quarter resolution                     │
├─────────────────────────────────────────┤
│  V Plane (Red-difference Chrominance)   │  (width/2) × (height/2) bytes
│  Quarter resolution                     │
└─────────────────────────────────────────┘

Total size = width × height × 1.5 bytes
Example: 1280×720 = 1,382,400 bytes (~1.3 MB per frame)
```

### Buffer Sizes

| Resolution | Y Buffer (bytes) | U Buffer (bytes) | V Buffer (bytes) | Total (bytes) |
|------------|------------------|------------------|------------------|---------------|
| 360p (640×360) | 230,400 | 57,600 | 57,600 | 345,600 |
| 720p (1280×720) | 921,600 | 230,400 | 230,400 | 1,382,400 |
| 1080p (1920×1080) | 2,073,600 | 518,400 | 518,400 | 3,110,400 |
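
The sizes in the table follow directly from the memory layout. A minimal sketch of that arithmetic, assuming even dimensions and tightly packed planes with no row padding; `I420Layout` and `ComputeI420Layout` are hypothetical names, not part of the SDK:

```cpp
#include <cassert>
#include <cstddef>

// Hypothetical helper type (not part of the Zoom SDK). All values are in bytes.
struct I420Layout {
    std::size_t ySize;       // Size of the Y plane
    std::size_t chromaSize;  // Size of the U plane (and of the V plane)
    std::size_t uOffset;     // Where U starts in a contiguous Y-U-V frame
    std::size_t vOffset;     // Where V starts in a contiguous Y-U-V frame
    std::size_t total;       // Size of the whole frame
};

// Assumption: even width/height and no padding at the end of each row.
inline I420Layout ComputeI420Layout(std::size_t width, std::size_t height) {
    assert(width % 2 == 0 && height % 2 == 0);
    const std::size_t ySize = width * height;
    // One U sample and one V sample per 2x2 block of pixels
    const std::size_t chromaSize = (width / 2) * (height / 2);
    return {ySize, chromaSize, ySize, ySize + chromaSize, ySize + 2 * chromaSize};
}
```

Comparing `total` with `GetBufferLen()` on the first frame is a cheap sanity check on the packed-plane assumption.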

---

## Complete Working Code

### RawVideoCapture.h

```cpp
#pragma once
#include <windows.h>
#include <fstream>
#include <string>
#include <mutex>
#include "zoom_video_sdk_interface.h"
#include "zoom_sdk_raw_data_def.h"

USING_ZOOM_VIDEO_SDK_NAMESPACE

class RawVideoCapture : public IZoomVideoSDKRawDataPipeDelegate {
public:
    RawVideoCapture(const std::string& outputPath);
    ~RawVideoCapture();
    
    // IZoomVideoSDKRawDataPipeDelegate
    // (also override any other pure virtual methods your SDK headers declare)
    void onRawDataFrameReceived(YUVRawDataI420* data) override;
    void onRawDataStatusChanged(RawDataStatus status) override;
    
    // Statistics
    int GetFrameCount() const { return m_frameCount; }
    int GetWidth() const { return m_width; }
    int GetHeight() const { return m_height; }
    
private:
    std::ofstream m_outputFile;
    std::mutex m_mutex;
    int m_frameCount;
    int m_width;
    int m_height;
    std::string m_outputPath;
};
```

### RawVideoCapture.cpp

```cpp
#include "RawVideoCapture.h"
#include <iostream>

RawVideoCapture::RawVideoCapture(const std::string& outputPath)
    : m_outputPath(outputPath)
    , m_frameCount(0)
    , m_width(0)
    , m_height(0) {
    
    m_outputFile.open(outputPath, std::ios::binary);
    if (!m_outputFile.is_open()) {
        std::cerr << "Failed to open output file: " << outputPath << std::endl;
    }
}

RawVideoCapture::~RawVideoCapture() {
    std::lock_guard<std::mutex> lock(m_mutex);
    if (m_outputFile.is_open()) {
        m_outputFile.close();
    }
    std::cout << "Captured " << m_frameCount << " frames" << std::endl;
}

void RawVideoCapture::onRawDataFrameReceived(YUVRawDataI420* data) {
    if (!data) return;
    
    std::lock_guard<std::mutex> lock(m_mutex);
    
    int width = data->GetStreamWidth();
    int height = data->GetStreamHeight();
    
    // Detect resolution change
    if (width != m_width || height != m_height) {
        std::cout << "Resolution: " << width << "x" << height << std::endl;
        m_width = width;
        m_height = height;
    }
    
    // Calculate buffer sizes
    size_t ySize = width * height;
    size_t uvSize = ySize / 4;  // Quarter resolution
    
    // Write YUV data to file
    if (m_outputFile.is_open()) {
        m_outputFile.write(data->GetYBuffer(), ySize);
        m_outputFile.write(data->GetUBuffer(), uvSize);
        m_outputFile.write(data->GetVBuffer(), uvSize);
    }
    
    m_frameCount++;
    
    // Log progress every 100 frames
    if (m_frameCount % 100 == 0) {
        std::cout << "Captured " << m_frameCount << " frames" << std::endl;
    }
}

void RawVideoCapture::onRawDataStatusChanged(RawDataStatus status) {
    if (status == RawData_On) {
        std::cout << "Raw data started" << std::endl;
    } else {
        std::cout << "Raw data stopped" << std::endl;
    }
}
```
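
`RawVideoCapture` logs a resolution change but keeps appending to the same file, and a headerless file can only be read back at one frame size. One way around this is to start a new file whenever the size changes. A minimal sketch, assuming packed planes and even dimensions; `SegmentedYuvWriter` and its `<base>_<index>_<W>x<H>.yuv` naming scheme are hypothetical:

```cpp
#include <cassert>
#include <fstream>
#include <string>
#include <utility>

// Hypothetical helper (not part of the Zoom SDK): one output file per resolution run.
class SegmentedYuvWriter {
public:
    explicit SegmentedYuvWriter(std::string baseName)
        : m_baseName(std::move(baseName)) {}

    // Assumption: planes are tightly packed and width/height are even.
    // Returns false if the file could not be opened or written.
    bool WriteFrame(const char* y, const char* u, const char* v,
                    unsigned width, unsigned height) {
        assert(y && u && v);
        if (!m_file.is_open() || width != m_width || height != m_height) {
            OpenSegment(width, height);
        }
        const std::streamsize ySize = static_cast<std::streamsize>(width) * height;
        const std::streamsize uvSize = ySize / 4;
        m_file.write(y, ySize);
        m_file.write(u, uvSize);
        m_file.write(v, uvSize);
        return m_file.good();
    }

    void Close() {
        if (m_file.is_open()) m_file.close();
    }

    const std::string& CurrentPath() const { return m_currentPath; }

private:
    // Closes the current file and opens a new one named after the frame size.
    void OpenSegment(unsigned width, unsigned height) {
        Close();
        m_width = width;
        m_height = height;
        m_currentPath = m_baseName + "_" + std::to_string(m_segmentIndex++) + "_" +
                        std::to_string(width) + "x" + std::to_string(height) + ".yuv";
        m_file.open(m_currentPath, std::ios::binary);
    }

    std::string m_baseName;
    std::string m_currentPath;
    std::ofstream m_file;
    unsigned m_width = 0;
    unsigned m_height = 0;
    int m_segmentIndex = 0;
};
```

Encoding the size in the filename also records the value needed later for `-video_size`. The class does no locking of its own, so call it under the same mutex as the rest of the callback.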

### Using It in a Delegate

```cpp
#include <iostream>
#include <map>
#include <string>
#include "RawVideoCapture.h"

class MyDelegate : public IZoomVideoSDKDelegate {
private:
    IZoomVideoSDK* m_sdk;
    std::map<IZoomVideoSDKUser*, RawVideoCapture*> m_captures;
    std::map<IZoomVideoSDKUser*, IZoomVideoSDKRawDataPipe*> m_pipes;
    
public:
    MyDelegate(IZoomVideoSDK* sdk) : m_sdk(sdk) {}
    
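    ~MyDelegate() {
        // Unsubscribe before deleting so the SDK cannot call a freed delegate
        // (assumes the pipes are still valid, i.e. this runs before SDK cleanup)
        for (auto& pair : m_captures) {
            auto pipeIt = m_pipes.find(pair.first);
            if (pipeIt != m_pipes.end()) pipeIt->second->unSubscribe(pair.second);
            delete pair.second;
        }
    }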
    
    void onUserVideoStatusChanged(IZoomVideoSDKVideoHelper* helper,
                                   IVideoSDKVector<IZoomVideoSDKUser*>* userList) override {
        IZoomVideoSDKUser* myself = m_sdk->getSessionInfo()->getMyself();
        
        for (int i = 0; i < userList->GetCount(); i++) {
            IZoomVideoSDKUser* user = userList->GetItem(i);
            
            ZoomVideoSDKVideoStatus status = user->GetVideoPipe()->getVideoStatus();
            
            if (status.isOn) {
                // Start capture if not already capturing
                if (m_captures.find(user) == m_captures.end()) {
                    StartCapture(user);
                }
            } else {
                // Stop capture
                StopCapture(user);
            }
        }
    }
    
    void StartCapture(IZoomVideoSDKUser* user) {
        // Create unique filename
        std::wstring name = user->getUserName();
        std::string filename = "video_" + 
            std::string(name.begin(), name.end()) + ".yuv";
        
        // Create capture delegate
        RawVideoCapture* capture = new RawVideoCapture(filename);
        m_captures[user] = capture;
        
        // Subscribe to raw data
        IZoomVideoSDKRawDataPipe* pipe = user->GetVideoPipe();
        if (pipe) {
            ZoomVideoSDKErrors err = pipe->subscribe(
                ZoomVideoSDKResolution_720P,
                capture
            );
            
            if (err == ZoomVideoSDKErrors_Success) {
                m_pipes[user] = pipe;
                std::wcout << L"Started capture for: " << user->getUserName() << std::endl;
            } else {
                std::wcout << L"Failed to subscribe: " << err << std::endl;
                delete capture;
                m_captures.erase(user);
            }
        }
    }
    
    void StopCapture(IZoomVideoSDKUser* user) {
        auto pipeIt = m_pipes.find(user);
        auto captureIt = m_captures.find(user);
        
        if (pipeIt != m_pipes.end() && captureIt != m_captures.end()) {
            pipeIt->second->unSubscribe(captureIt->second);
            delete captureIt->second;
            
            m_pipes.erase(pipeIt);
            m_captures.erase(captureIt);
            
            std::wcout << L"Stopped capture for: " << user->getUserName() << std::endl;
        }
    }
    
    void onUserLeave(IZoomVideoSDKUserHelper* helper,
                     IVideoSDKVector<IZoomVideoSDKUser*>* userList) override {
        for (int i = 0; i < userList->GetCount(); i++) {
            StopCapture(userList->GetItem(i));
        }
    }
    
    // ... other callbacks
};
```
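
`StopCapture` depends on ordering: unsubscribe first, then delete the delegate. That rule can be moved into a small RAII wrapper so every exit path follows it. A sketch, assuming no frame callbacks arrive after `unSubscribe` returns and that the pipe outlives the wrapper; `ScopedSubscription` is a hypothetical name, and it is templated only so it compiles without the SDK headers:

```cpp
#include <cassert>
#include <memory>
#include <utility>

// Hypothetical helper (not part of the Zoom SDK).
// Takes ownership of a delegate that is already subscribed to `pipe`.
template <typename Pipe, typename Delegate>
class ScopedSubscription {
public:
    ScopedSubscription(Pipe* pipe, std::unique_ptr<Delegate> delegate)
        : m_pipe(pipe), m_delegate(std::move(delegate)) {
        assert(m_pipe && m_delegate);
    }

    // The destructor body runs before members are destroyed, so the
    // unsubscribe call happens before m_delegate deletes the delegate.
    // Assumption: the pipe is still valid and stops calling back afterwards.
    ~ScopedSubscription() { m_pipe->unSubscribe(m_delegate.get()); }

    // Copying would unsubscribe and delete the same delegate twice
    ScopedSubscription(const ScopedSubscription&) = delete;
    ScopedSubscription& operator=(const ScopedSubscription&) = delete;

private:
    Pipe* m_pipe;
    std::unique_ptr<Delegate> m_delegate;
};
```

With this wrapper, `m_captures` and `m_pipes` could collapse into one map from user to `std::unique_ptr<ScopedSubscription<IZoomVideoSDKRawDataPipe, RawVideoCapture>>`, and stopping a capture becomes a single `erase(user)`.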

---

## Playing Raw YUV Files

Raw YUV files have no header, so you must specify the frame size and pixel format (and, for correct playback speed, the frame rate) explicitly.

### Play with FFplay

```cmd
ffplay -video_size 1280x720 -pixel_format yuv420p -f rawvideo video.yuv
```

### Convert to MP4

```cmd
ffmpeg -video_size 1280x720 -pixel_format yuv420p -framerate 30 -f rawvideo -i video.yuv -c:v libx264 output.mp4
```

### Key FFmpeg Flags

| Flag | Description |
|------|-------------|
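| `-video_size WxH` | Frame dimensions; must match the captured frames, which can differ from the resolution you subscribed at |
| `-pixel_format yuv420p` | I420/YUV420 planar format |
| `-f rawvideo` | Raw video input (no container) |
| `-framerate 30` | Assumed input frame rate (the file stores no timing) |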
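
Both `-video_size` and `-framerate` are guesses unless you check them against the capture. A minimal sketch of two checks, assuming packed I420 frames and a capture duration you measured yourself; `RawFileCheck`, `CheckRawI420Size`, and `EstimateFrameRate` are hypothetical names:

```cpp
#include <cassert>
#include <cstdint>

// Hypothetical result type (not part of the Zoom SDK or FFmpeg).
struct RawFileCheck {
    std::uint64_t frames;         // Whole frames that fit in the file
    std::uint64_t leftoverBytes;  // Non-zero: wrong size, mixed sizes, or truncation
};

// Assumption: packed I420, so one frame is width * height * 1.5 bytes.
inline RawFileCheck CheckRawI420Size(std::uint64_t fileBytes,
                                     unsigned width, unsigned height) {
    const std::uint64_t frameBytes =
        static_cast<std::uint64_t>(width) * height * 3 / 2;
    assert(frameBytes > 0);
    return {fileBytes / frameBytes, fileBytes % frameBytes};
}

// Average rate over the capture, usable as the -framerate value.
inline double EstimateFrameRate(std::uint64_t frames, double elapsedSeconds) {
    assert(elapsedSeconds > 0.0);
    return static_cast<double>(frames) / elapsedSeconds;
}
```

A zero remainder is necessary but not sufficient: a 720p frame is exactly four 360p frames, so a 720p file also divides evenly at 640×360.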

---

## YUV to RGB Conversion

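To display frames yourself, convert YUV420 to RGB. The caller must supply an `rgbBuffer` of at least `width × height × 3` bytes, which this function fills in BGR byte order: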

```cpp
void ConvertYUV420ToRGB(YUVRawDataI420* data, unsigned char* rgbBuffer) {
    int width = data->GetStreamWidth();
    int height = data->GetStreamHeight();
    
    char* yBuffer = data->GetYBuffer();
    char* uBuffer = data->GetUBuffer();
    char* vBuffer = data->GetVBuffer();
    
    for (int y = 0; y < height; y++) {
        for (int x = 0; x < width; x++) {
            int yIndex = y * width + x;
            int uvIndex = (y / 2) * (width / 2) + (x / 2);
            
            int Y = (unsigned char)yBuffer[yIndex];
            int U = (unsigned char)uBuffer[uvIndex];
            int V = (unsigned char)vBuffer[uvIndex];
            
            // ITU-R BT.601, limited range (Y 16-235, U/V 16-240), coefficients scaled by 256
            int C = Y - 16;
            int D = U - 128;
            int E = V - 128;
            
            int R = (298 * C + 409 * E + 128) >> 8;
            int G = (298 * C - 100 * D - 208 * E + 128) >> 8;
            int B = (298 * C + 516 * D + 128) >> 8;
            
            // Clamp to [0, 255]
            R = (R < 0) ? 0 : (R > 255) ? 255 : R;
            G = (G < 0) ? 0 : (G > 255) ? 255 : G;
            B = (B < 0) ? 0 : (B > 255) ? 255 : B;
            
            // Store as BGR (byte order of 24-bit Windows DIBs), with no row padding
            int rgbIndex = yIndex * 3;
            rgbBuffer[rgbIndex + 0] = (unsigned char)B;
            rgbBuffer[rgbIndex + 1] = (unsigned char)G;
            rgbBuffer[rgbIndex + 2] = (unsigned char)R;
        }
    }
}
```
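
The constants 298, 409, 100, 208, and 516 come from the BT.601 luma weights (Kr = 0.299, Kb = 0.114), the limited-range scale factors, and a multiplication by 256 that the `>> 8` undoes. A sketch of that derivation, assuming limited-range input; `FixedPointCoeffs` and `DeriveCoeffs` are hypothetical names:

```cpp
#include <cassert>
#include <cmath>

// Hypothetical type: magnitudes of the integer coefficients, scaled by 256.
struct FixedPointCoeffs {
    int y;   // Multiplies C in all three channels
    int rV;  // Multiplies E, added to R
    int gU;  // Multiplies D, subtracted from G
    int gV;  // Multiplies E, subtracted from G
    int bU;  // Multiplies D, added to B
};

// Assumption: limited range, so luma spans 219 codes and chroma spans 224.
inline FixedPointCoeffs DeriveCoeffs(double kr, double kb) {
    assert(kr > 0.0 && kb > 0.0 && kr + kb < 1.0);
    const double kg = 1.0 - kr - kb;
    const double lumaScale = 255.0 / 219.0;
    const double chromaScale = 255.0 / 224.0;
    // Scale by 256 and round to the nearest integer
    auto toFixed = [](double v) { return static_cast<int>(std::lround(v * 256.0)); };

    return {toFixed(lumaScale),
            toFixed(2.0 * (1.0 - kr) * chromaScale),
            toFixed(2.0 * (1.0 - kb) * kb / kg * chromaScale),
            toFixed(2.0 * (1.0 - kr) * kr / kg * chromaScale),
            toFixed(2.0 * (1.0 - kb) * chromaScale)};
}
```

`DeriveCoeffs(0.299, 0.114)` reproduces the five constants in the loop. If colors look slightly off, the BT.709 weights (`0.2126`, `0.0722`) give 298, 459, 55, 136, and 541; which matrix and range a given stream uses is something to verify rather than assume.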

---

## YUVRawDataI420 Methods

| Method | Returns | Description |
|--------|---------|-------------|
| `GetYBuffer()` | `char*` | Y plane (luminance) |
| `GetUBuffer()` | `char*` | U plane (blue-difference chrominance) |
| `GetVBuffer()` | `char*` | V plane (red-difference chrominance) |
| `GetStreamWidth()` | `unsigned int` | Frame width in pixels |
| `GetStreamHeight()` | `unsigned int` | Frame height in pixels |
| `GetRotation()` | `unsigned int` | Frame rotation in degrees: 0, 90, 180, or 270 |
| `GetTimeStamp()` | `unsigned long long` | Frame timestamp |
| `GetBufferLen()` | `unsigned int` | Total buffer size |
| `CanAddRef()` | `bool` | Whether the frame can be retained with `AddRef()` |
| `AddRef()` | `bool` | Add a reference so the frame outlives the callback |
| `Release()` | `int` | Release a reference taken with `AddRef()` |
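
The capture and conversion code on this page ignores `GetRotation()`, so a rotated stream would come out sideways or upside down. A minimal sketch of rotating one plane, assuming the value means "rotate clockwise by this many degrees to display upright" (check the direction against a real stream); `RotatePlaneClockwise` is a hypothetical name:

```cpp
#include <cassert>
#include <cstddef>
#include <cstdint>
#include <vector>

// Hypothetical helper (not part of the Zoom SDK).
// Assumption: packed plane, and `degrees` is a clockwise rotation.
// For 90 and 270 the output is `height` wide and `width` tall.
inline std::vector<std::uint8_t> RotatePlaneClockwise(const std::uint8_t* src,
                                                      std::size_t width,
                                                      std::size_t height,
                                                      unsigned degrees) {
    assert(degrees == 0 || degrees == 90 || degrees == 180 || degrees == 270);
    std::vector<std::uint8_t> dst(width * height);

    for (std::size_t y = 0; y < height; ++y) {
        for (std::size_t x = 0; x < width; ++x) {
            // Destination index = newRow * newWidth + newColumn
            std::size_t target;
            switch (degrees) {
                case 90:  target = x * height + (height - 1 - y); break;
                case 180: target = (height - 1 - y) * width + (width - 1 - x); break;
                case 270: target = (width - 1 - x) * height + y; break;
                default:  target = y * width + x; break;  // 0 degrees: plain copy
            }
            dst[target] = src[y * width + x];
        }
    }
    return dst;
}
```

Call it three times per frame: once for Y at `width × height`, and once each for U and V at `(width/2) × (height/2)`.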

---

## Performance Tips

### 1. Pre-allocate Buffers

```cpp
class OptimizedCapture : public IZoomVideoSDKRawDataPipeDelegate {
    unsigned char* m_rgbBuffer = nullptr;
    int m_bufferSize = 0;
    
    void onRawDataFrameReceived(YUVRawDataI420* data) override {
        int size = data->GetStreamWidth() * data->GetStreamHeight() * 3;
        
        // Reallocate only if needed
        if (size != m_bufferSize) {
            delete[] m_rgbBuffer;
            m_rgbBuffer = new unsigned char[size];
            m_bufferSize = size;
        }
        
        // Process...
    }
};
```

### 2. Process on a Separate Thread

```cpp
void onRawDataFrameReceived(YUVRawDataI420* data) override {
    // Add reference so frame survives after callback
    if (data->CanAddRef()) {
        data->AddRef();
        
        // Queue for processing thread
        m_frameQueue.push(data);
    }
}

// Processing thread
void ProcessingLoop() {
    while (m_running) {
        YUVRawDataI420* frame = m_frameQueue.pop();
        if (frame) {
            ProcessFrame(frame);
            frame->Release();  // Release when done
        }
    }
}
```
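
The type of `m_frameQueue` is left open above. If processing is slower than capture, an unbounded queue keeps accumulating retained frames, so one option is a bounded blocking queue that drops the oldest frame. A sketch, assuming every pushed frame holds one reference and that `Release()` may be called from either thread; `BoundedFrameQueue` and the drop-oldest policy are illustrative choices, not SDK features:

```cpp
#include <cassert>
#include <condition_variable>
#include <cstddef>
#include <deque>
#include <mutex>

// Hypothetical helper (not part of the Zoom SDK).
// Assumption: each queued Frame* owns one reference, freed with Release().
template <typename Frame>
class BoundedFrameQueue {
public:
    explicit BoundedFrameQueue(std::size_t capacity) : m_capacity(capacity) {
        assert(capacity > 0);
    }

    // Releases any frames the consumer never picked up
    ~BoundedFrameQueue() {
        for (Frame* frame : m_frames) frame->Release();
    }

    // Never waits for space: when full, the oldest frame is released instead.
    void push(Frame* frame) {
        Frame* dropped = nullptr;
        {
            std::lock_guard<std::mutex> lock(m_mutex);
            if (m_closed) {
                dropped = frame;  // Shutting down: do not accept new frames
            } else {
                if (m_frames.size() >= m_capacity) {
                    dropped = m_frames.front();
                    m_frames.pop_front();
                }
                m_frames.push_back(frame);
            }
        }
        m_ready.notify_one();
        if (dropped) dropped->Release();  // Outside the lock
    }

    // Blocks until a frame arrives; returns nullptr once closed and empty.
    Frame* pop() {
        std::unique_lock<std::mutex> lock(m_mutex);
        m_ready.wait(lock, [this] { return m_closed || !m_frames.empty(); });
        if (m_frames.empty()) return nullptr;
        Frame* frame = m_frames.front();
        m_frames.pop_front();
        return frame;
    }

    // Wakes a blocked consumer so it can exit.
    void close() {
        {
            std::lock_guard<std::mutex> lock(m_mutex);
            m_closed = true;
        }
        m_ready.notify_all();
    }

private:
    std::mutex m_mutex;
    std::condition_variable m_ready;
    std::deque<Frame*> m_frames;
    std::size_t m_capacity;
    bool m_closed = false;
};
```

Declare it as `BoundedFrameQueue<YUVRawDataI420> m_frameQueue{4};` (the capacity is arbitrary). On shutdown, set `m_running` to `false`, call `close()`, and then join the processing thread. Dropping the oldest frame keeps latency low for live processing; a recorder that needs every frame would want a different policy.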

### 3. Use Lower Resolution for Processing

```cpp
// Subscribe at lower resolution for AI processing
pipe->subscribe(ZoomVideoSDKResolution_360P, aiDelegate);

// Subscribe at higher resolution for display (Canvas API)
user->GetVideoCanvas()->subscribeWithView(hwnd, aspect, ZoomVideoSDKResolution_720P);
```
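
To see what the lower subscription saves, multiply the frame size by the frame rate. A rough estimate, assuming a steady rate of $f = 30$ frames per second (the symbols $W$, $H$, $f$, and $R$ are introduced here for illustration):

$$
\begin{aligned}
R &= 1.5 \, W H f \\
R_{720p} &= 1.5 \times 1280 \times 720 \times 30 = 41{,}472{,}000 \ \text{bytes/s} \\
R_{360p} &= 1.5 \times 640 \times 360 \times 30 = 10{,}368{,}000 \ \text{bytes/s}
\end{aligned}
$$

Halving both dimensions cuts the raw data rate, and the number of pixels to process, by a factor of four.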

---

## Related Documentation

- [Canvas vs Raw Data](../concepts/canvas-vs-raw-data.md) - Choose your approach
- [Video Rendering](video-rendering.md) - Canvas API (easier)
- [API Reference](../references/windows-reference.md) - Full method signatures

---

**TL;DR**: Subscribe via `GetVideoPipe()->subscribe(resolution, delegate)`, receive frames in `onRawDataFrameReceived()`, write Y/U/V buffers to file or convert to RGB.
