# Screen Share Subscription - Complete Guide

## Overview

Subscribing to a screen share in the Zoom Video SDK is **fundamentally different** from subscribing to video: the stream comes from a per-share object delivered in a callback, not from the user object. This guide explains why and provides code for both the Canvas API and Raw Data approaches.

## Why Screen Share is Different from Video

| Aspect | Video | Screen Share |
|--------|-------|--------------|
| **Streams per user** | One video stream | Multiple share streams possible (multi-share) |
| **Access method** | `user->GetVideoCanvas()` | `IZoomVideoSDKShareAction*` from callback |
| **Subscription timing** | `onUserVideoStatusChanged` | `onUserShareStatusChanged` |
| **Key object** | `IZoomVideoSDKUser*` | `IZoomVideoSDKShareAction*` |

**The critical difference**: A user can have multiple active share actions at the same time (e.g., a screen and a whiteboard). Each `IZoomVideoSDKShareAction` passed to the callback represents one specific share stream, so the user object alone cannot identify which stream you mean.
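
A minimal sketch of what this means for your bookkeeping. `MockUser`, `MockShareAction`, `ShareEvent`, and both counting functions are hypothetical stand-ins (not SDK types) so the example compiles without the SDK:

```cpp
#include <cassert>
#include <cstddef>
#include <map>
#include <vector>

// Hypothetical stand-ins for IZoomVideoSDKUser and IZoomVideoSDKShareAction
struct MockUser {};
struct MockShareAction {};

// One "share started" notification: who is sharing, and which share it is
struct ShareEvent {
    MockUser* user;
    MockShareAction* action;
};

// Keyed by user: a second share from the same user overwrites the first
std::size_t CountTrackedByUser(const std::vector<ShareEvent>& events) {
    std::map<MockUser*, MockShareAction*> byUser;
    for (const auto& e : events) {
        assert(e.user != nullptr);
        byUser[e.user] = e.action;
    }
    return byUser.size();
}

// Keyed by action: every share keeps its own entry
std::size_t CountTrackedByAction(const std::vector<ShareEvent>& events) {
    std::map<MockShareAction*, MockUser*> byAction;
    for (const auto& e : events) {
        assert(e.action != nullptr);
        byAction[e.action] = e.user;
    }
    return byAction.size();
}
```

With one user and two share actions, `CountTrackedByUser` returns 1 (the first share is lost and could never be unsubscribed), while `CountTrackedByAction` returns 2.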

## The Wrong Way (Common Mistake)

```cpp
// WRONG - This won't work for remote screen shares!
IZoomVideoSDKUser* sharingUser = ...;
IZoomVideoSDKCanvas* shareCanvas = sharingUser->GetShareCanvas();
shareCanvas->subscribeWithView(hwnd, aspect);  // May fail or show nothing!
```

**Why it fails**: `GetShareCanvas()` on the user object doesn't give you access to the active share stream. You MUST use the `IZoomVideoSDKShareAction*` provided in the callback.

## The Correct Way

### Canvas API (Recommended)

The Canvas API lets the SDK render the shared screen directly to your window handle.

```cpp
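#include <windows.h>
#include <map>
#include "zoom_video_sdk_api.h"
#include "zoom_video_sdk_interface.h"
#include "zoom_video_sdk_delegate_interface.h"

USING_ZOOM_VIDEO_SDK_NAMESPACE

// Only the share callback is shown; implement the remaining
// IZoomVideoSDKDelegate methods as well
class MyDelegate : public IZoomVideoSDKDelegate {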
private:
    HWND shareWindow_;
    std::map<IZoomVideoSDKShareAction*, bool> activeShares_;
    
public:
    MyDelegate(HWND shareWnd) : shareWindow_(shareWnd) {}
    
    void onUserShareStatusChanged(
        IZoomVideoSDKShareHelper* pShareHelper,
        IZoomVideoSDKUser* pUser,
        IZoomVideoSDKShareAction* pShareAction) override 
    {
        if (!pShareAction) return;
        
        ZoomVideoSDKShareStatus status = pShareAction->getShareStatus();
        ZoomVideoSDKShareType type = pShareAction->getShareType();
        
        // Get user name for logging
        const zchar_t* userName = pUser ? pUser->getUserName() : L"Unknown";
        
        switch (status) {
            case ZoomVideoSDKShareStatus_Start:
            case ZoomVideoSDKShareStatus_Resume:
                SubscribeToShare(pShareAction, userName);
                break;
                
            case ZoomVideoSDKShareStatus_Pause:
                // Share is paused - you may want to show a "Paused" overlay
                // The subscription remains active
                break;
                
            case ZoomVideoSDKShareStatus_Stop:
                UnsubscribeFromShare(pShareAction, userName);
                break;
                
            default:
                break;  // Ignore any other status values
        }
    }
    
private:
    void SubscribeToShare(IZoomVideoSDKShareAction* pShareAction, 
                          const zchar_t* userName) 
    {
        // Prevent duplicate subscriptions
        if (activeShares_.find(pShareAction) != activeShares_.end()) {
            return;
        }
        
        // Get the share canvas from the ShareAction (NOT from the user!)
        IZoomVideoSDKCanvas* shareCanvas = pShareAction->getShareCanvas();
        if (!shareCanvas) {
            // Error: Share canvas not available
            return;
        }
        
        // Subscribe with Canvas API
        ZoomVideoSDKErrors ret = shareCanvas->subscribeWithView(
            shareWindow_,
            ZoomVideoSDKVideoAspect_Original  // Show full content, letterbox if needed
        );
        
        if (ret == ZoomVideoSDKErrors_Success) {
            activeShares_[pShareAction] = true;
            // Successfully subscribed to share from [userName]
        } else {
            // Failed to subscribe: error code [ret]
        }
    }
    
    void UnsubscribeFromShare(IZoomVideoSDKShareAction* pShareAction,
                              const zchar_t* userName)
    {
        auto it = activeShares_.find(pShareAction);
        if (it == activeShares_.end()) {
            return;  // Not subscribed
        }
        
        IZoomVideoSDKCanvas* shareCanvas = pShareAction->getShareCanvas();
        if (shareCanvas) {
            shareCanvas->unSubscribeWithView(shareWindow_);
        }
        
        activeShares_.erase(it);
        // Unsubscribed from share
    }
};
```
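
This delegate points every share at the same `shareWindow_`, so two simultaneous shares would target one window. One way to support multi-share is to give each share action its own window. A minimal sketch, assuming your app creates the windows up front; `ShareWindowPool`, `MockShareAction`, and `WindowHandle` (standing in for `HWND`) are hypothetical names, not SDK types:

```cpp
#include <cassert>
#include <map>
#include <utility>
#include <vector>

// Hypothetical stand-ins for HWND and IZoomVideoSDKShareAction
using WindowHandle = void*;
struct MockShareAction {};

// Hypothetical helper: assigns at most one window to each share action
class ShareWindowPool {
public:
    explicit ShareWindowPool(std::vector<WindowHandle> windows)
        : free_(std::move(windows)) {}

    // Returns the window for this share, or nullptr if none is free.
    // Repeated calls (Start, then Resume) return the same window.
    WindowHandle Acquire(MockShareAction* action) {
        assert(action != nullptr);
        auto it = assigned_.find(action);
        if (it != assigned_.end()) return it->second;
        if (free_.empty()) return nullptr;

        WindowHandle window = free_.back();
        free_.pop_back();
        assigned_.emplace(action, window);
        return window;
    }

    // Returns the window to the pool and reports which one it was,
    // or nullptr if this share had no window
    WindowHandle Release(MockShareAction* action) {
        auto it = assigned_.find(action);
        if (it == assigned_.end()) return nullptr;

        WindowHandle window = it->second;
        assigned_.erase(it);
        free_.push_back(window);
        return window;
    }

private:
    std::vector<WindowHandle> free_;
    std::map<MockShareAction*, WindowHandle> assigned_;
};
```

In the delegate, you would pass the result of `Acquire` to `subscribeWithView` and the result of `Release` to `unSubscribeWithView`, so each share is unsubscribed from the window it was actually drawn to.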

### Raw Data Pipe (Advanced)

Use Raw Data when you need to process the shared screen frames yourself (recording, effects, computer vision).

```cpp
class ShareRawDataDelegate : public IZoomVideoSDKRawDataPipeDelegate {
private:
    std::function<void(YUVRawDataI420*)> frameCallback_;
    
public:
    ShareRawDataDelegate(std::function<void(YUVRawDataI420*)> callback)
        : frameCallback_(callback) {}
    
    void onRawDataFrameReceived(YUVRawDataI420* data) override {
        if (!data) return;
        
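        // Read the size per frame rather than caching it once
        int width = data->GetStreamWidth();
        int height = data->GetStreamHeight();
        if (width <= 0 || height <= 0) return;
        
        // Share frames can be large (1080p, 4K): process them quickly, or
        // copy the data and queue it for async processing. Don't assume
        // the pointer stays valid after this callback returns.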
        
        if (frameCallback_) {
            frameCallback_(data);
        }
    }
    
    void onRawDataStatusChanged(RawDataStatus status) override {
        switch (status) {
            case RawData_On:
                // Share raw data stream started
                break;
            case RawData_Off:
                // Share raw data stream stopped
                break;
        }
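    }
    
    // Check your SDK headers and implement any other pure virtual
    // callbacks this interface declares in your SDK version
};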

class MyDelegate : public IZoomVideoSDKDelegate {
private:
    std::map<IZoomVideoSDKShareAction*, ShareRawDataDelegate*> shareDataDelegates_;
    
public:
    void onUserShareStatusChanged(
        IZoomVideoSDKShareHelper* pShareHelper,
        IZoomVideoSDKUser* pUser,
        IZoomVideoSDKShareAction* pShareAction) override 
    {
        if (!pShareAction) return;
        
        ZoomVideoSDKShareStatus status = pShareAction->getShareStatus();
        
        if (status == ZoomVideoSDKShareStatus_Start || 
            status == ZoomVideoSDKShareStatus_Resume) 
        {
            SubscribeToShareRawData(pShareAction);
        }
        else if (status == ZoomVideoSDKShareStatus_Stop) 
        {
            UnsubscribeFromShareRawData(pShareAction);
        }
    }
    
private:
    void SubscribeToShareRawData(IZoomVideoSDKShareAction* pShareAction) {
        if (shareDataDelegates_.find(pShareAction) != shareDataDelegates_.end()) {
            return;  // Already subscribed
        }
        
        // Get the raw data pipe from ShareAction
        IZoomVideoSDKRawDataPipe* sharePipe = pShareAction->getSharePipe();
        if (!sharePipe) {
            return;
        }
        
        // Create delegate to receive frames
        auto* delegate = new ShareRawDataDelegate([](YUVRawDataI420* frame) {
            // Process share frame here
            // Example: save to file, apply effects, send to encoder
            ProcessShareFrame(frame);
        });
        
        // Subscribe with desired resolution
        ZoomVideoSDKErrors ret = sharePipe->subscribe(
            ZoomVideoSDKResolution_1080P,  // Request high quality for screen share
            delegate
        );
        
        if (ret == ZoomVideoSDKErrors_Success) {
            shareDataDelegates_[pShareAction] = delegate;
        } else {
            delete delegate;
        }
    }
    
    void UnsubscribeFromShareRawData(IZoomVideoSDKShareAction* pShareAction) {
        auto it = shareDataDelegates_.find(pShareAction);
        if (it == shareDataDelegates_.end()) {
            return;
        }
        
        IZoomVideoSDKRawDataPipe* sharePipe = pShareAction->getSharePipe();
        if (sharePipe) {
            sharePipe->unSubscribe(it->second);
        }
        
        delete it->second;
        shareDataDelegates_.erase(it);
    }
    
    static void ProcessShareFrame(YUVRawDataI420* frame) {
        // Your frame processing logic
        // Note: This runs on an SDK thread - don't block it!
    }
};
```
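
To keep the SDK thread free, you can copy each frame in the callback and hand it to a worker thread. A minimal sketch using a bounded queue that drops the oldest frame when full. It assumes tightly packed I420 planes (no row padding; check this against your SDK version), and `OwnedFrame`, `CopyI420`, and `FrameQueue` are hypothetical helpers, not SDK APIs:

```cpp
#include <cassert>
#include <condition_variable>
#include <cstddef>
#include <deque>
#include <mutex>
#include <utility>
#include <vector>

// Hypothetical container that owns a copy of one frame
struct OwnedFrame {
    int width = 0;
    int height = 0;
    std::vector<char> data;  // Y plane, then U plane, then V plane
};

// Assumption: planes are tightly packed (stride equals plane width)
OwnedFrame CopyI420(int width, int height,
                    const char* y, const char* u, const char* v) {
    const std::size_t ySize = static_cast<std::size_t>(width) * height;
    // U and V are subsampled by 2 in each direction
    const std::size_t cSize =
        static_cast<std::size_t>(width / 2) * (height / 2);

    OwnedFrame frame;
    frame.width = width;
    frame.height = height;
    frame.data.reserve(ySize + 2 * cSize);
    frame.data.insert(frame.data.end(), y, y + ySize);
    frame.data.insert(frame.data.end(), u, u + cSize);
    frame.data.insert(frame.data.end(), v, v + cSize);
    return frame;
}

// Hypothetical bounded queue between the SDK thread and a worker thread
class FrameQueue {
public:
    explicit FrameQueue(std::size_t capacity) : capacity_(capacity) {
        assert(capacity_ > 0);
    }

    // SDK thread: never waits for space, drops the oldest frame when full
    void Push(OwnedFrame frame) {
        {
            std::lock_guard<std::mutex> lock(mutex_);
            if (frames_.size() == capacity_) frames_.pop_front();
            frames_.push_back(std::move(frame));
        }
        ready_.notify_one();
    }

    // Worker thread: waits for a frame; returns false once closed and drained
    bool Pop(OwnedFrame& out) {
        std::unique_lock<std::mutex> lock(mutex_);
        ready_.wait(lock, [this] { return closed_ || !frames_.empty(); });
        if (frames_.empty()) return false;
        out = std::move(frames_.front());
        frames_.pop_front();
        return true;
    }

    // Call when the share stops so the worker can exit
    void Close() {
        {
            std::lock_guard<std::mutex> lock(mutex_);
            closed_ = true;
        }
        ready_.notify_all();
    }

private:
    std::size_t capacity_;
    bool closed_ = false;
    std::deque<OwnedFrame> frames_;
    std::mutex mutex_;
    std::condition_variable ready_;
};
```

The bound matters because frames are large: a packed 1920x1080 I420 frame is 1920 × 1080 × 1.5 = 3,110,400 bytes. Dropping old frames suits live preview or computer vision; a recorder that needs every frame would want a larger capacity or a different policy.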

## Complete Working Example

This example covers the full share lifecycle (start, pause, resume, stop, and session leave). Delegate callbacks unrelated to sharing are abbreviated:

```cpp
#include <windows.h>
#include <map>
#include "zoom_video_sdk_api.h"
#include "zoom_video_sdk_interface.h"
#include "zoom_video_sdk_delegate_interface.h"

USING_ZOOM_VIDEO_SDK_NAMESPACE

class ScreenShareManager : public IZoomVideoSDKDelegate {
private:
    IZoomVideoSDK* sdk_;
    HWND mainShareWindow_;
    
    // Track active share subscriptions
    struct ShareSubscription {
        IZoomVideoSDKShareAction* action;
        IZoomVideoSDKUser* user;
        ZoomVideoSDKShareType type;
        bool isSubscribed;
    };
    std::vector<ShareSubscription> activeSubscriptions_;
    
public:
    ScreenShareManager(IZoomVideoSDK* sdk, HWND shareWindow)
        : sdk_(sdk), mainShareWindow_(shareWindow) {}
    
    // ==========================================
    // IZoomVideoSDKDelegate - Share Events
    // ==========================================
    
    void onUserShareStatusChanged(
        IZoomVideoSDKShareHelper* pShareHelper,
        IZoomVideoSDKUser* pUser,
        IZoomVideoSDKShareAction* pShareAction) override 
    {
        if (!pShareAction || !pUser) return;
        
        ZoomVideoSDKShareStatus status = pShareAction->getShareStatus();
        ZoomVideoSDKShareType type = pShareAction->getShareType();
        const zchar_t* userName = pUser->getUserName();
        
        // Check if this is our own share
        IZoomVideoSDKSession* session = sdk_->getSessionInfo();
        IZoomVideoSDKUser* myself = session ? session->getMyself() : nullptr;
        bool isMyShare = (pUser == myself);
        
        switch (status) {
            case ZoomVideoSDKShareStatus_Start:
                HandleShareStart(pShareAction, pUser, type, isMyShare);
                break;
                
            case ZoomVideoSDKShareStatus_Resume:
                HandleShareResume(pShareAction, pUser);
                break;
                
            case ZoomVideoSDKShareStatus_Pause:
                HandleSharePause(pShareAction, pUser);
                break;
                
            case ZoomVideoSDKShareStatus_Stop:
                HandleShareStop(pShareAction, pUser);
                break;
        }
    }
    
private:
    void HandleShareStart(IZoomVideoSDKShareAction* action, 
                          IZoomVideoSDKUser* user,
                          ZoomVideoSDKShareType type,
                          bool isMyShare) 
    {
        // Don't subscribe to our own share (we're sending it)
        if (isMyShare) {
            return;
        }
        
        // Get share canvas from the action
        IZoomVideoSDKCanvas* shareCanvas = action->getShareCanvas();
        if (!shareCanvas) {
            return;
        }
        
        // Choose aspect based on share type
        ZoomVideoSDKVideoAspect aspect = ZoomVideoSDKVideoAspect_Original;
        if (type == ZoomVideoSDKShareType_Camera) {
            // Camera share might benefit from pan-and-scan
            aspect = ZoomVideoSDKVideoAspect_PanAndScan;
        }
        
        // Subscribe to the share
        ZoomVideoSDKErrors ret = shareCanvas->subscribeWithView(
            mainShareWindow_,
            aspect
        );
        
        if (ret == ZoomVideoSDKErrors_Success) {
            ShareSubscription sub = {action, user, type, true};
            activeSubscriptions_.push_back(sub);
        }
    }
    
    void HandleShareResume(IZoomVideoSDKShareAction* action,
                           IZoomVideoSDKUser* user)
    {
        // Check if we need to re-subscribe
        auto* sub = FindSubscription(action);
        if (sub && !sub->isSubscribed) {
            IZoomVideoSDKCanvas* canvas = action->getShareCanvas();
            if (canvas) {
                canvas->subscribeWithView(mainShareWindow_, 
                    ZoomVideoSDKVideoAspect_Original);
                sub->isSubscribed = true;
            }
        }
    }
    
    void HandleSharePause(IZoomVideoSDKShareAction* action,
                          IZoomVideoSDKUser* user)
    {
        // Optionally show a "Share Paused" UI overlay
        // The canvas subscription remains active
        auto* sub = FindSubscription(action);
        if (sub) {
            // You could trigger UI update here
        }
    }
    
    void HandleShareStop(IZoomVideoSDKShareAction* action,
                         IZoomVideoSDKUser* user)
    {
        auto* sub = FindSubscription(action);
        if (!sub) return;
        
        // Unsubscribe from canvas
        IZoomVideoSDKCanvas* canvas = action->getShareCanvas();
        if (canvas && sub->isSubscribed) {
            canvas->unSubscribeWithView(mainShareWindow_);
        }
        
        // Remove from tracking
        RemoveSubscription(action);
        
        // Clear the share window or show placeholder
        InvalidateRect(mainShareWindow_, NULL, TRUE);
    }
    
    ShareSubscription* FindSubscription(IZoomVideoSDKShareAction* action) {
        for (auto& sub : activeSubscriptions_) {
            if (sub.action == action) {
                return &sub;
            }
        }
        return nullptr;
    }
    
    void RemoveSubscription(IZoomVideoSDKShareAction* action) {
        activeSubscriptions_.erase(
            std::remove_if(activeSubscriptions_.begin(), 
                           activeSubscriptions_.end(),
                           [action](const ShareSubscription& s) {
                               return s.action == action;
                           }),
            activeSubscriptions_.end()
        );
    }
    
public:
    // Clean up all subscriptions. Call this when leaving the session,
    // while the stored action pointers are still valid.
    void CleanupAllShares() {
        for (auto& sub : activeSubscriptions_) {
            if (sub.isSubscribed && sub.action) {
                IZoomVideoSDKCanvas* canvas = sub.action->getShareCanvas();
                if (canvas) {
                    canvas->unSubscribeWithView(mainShareWindow_);
                }
            }
        }
        activeSubscriptions_.clear();
    }
    
    // ==========================================
    // Remaining IZoomVideoSDKDelegate methods
    // (all are required; only some are shown for brevity)
    // ==========================================
    void onSessionJoin() override {}
    void onSessionLeave() override { CleanupAllShares(); }
    void onError(ZoomVideoSDKErrors errorCode) override {}
    void onUserJoin(IZoomVideoSDKUserHelper*, IVideoSDKVector<IZoomVideoSDKUser*>*) override {}
    void onUserLeave(IZoomVideoSDKUserHelper*, IVideoSDKVector<IZoomVideoSDKUser*>*) override {}
    void onUserVideoStatusChanged(IZoomVideoSDKVideoHelper*, IVideoSDKVector<IZoomVideoSDKUser*>*) override {}
    void onUserAudioStatusChanged(IZoomVideoSDKAudioHelper*, IVideoSDKVector<IZoomVideoSDKUser*>*) override {}
    // ... implement all other required callbacks as empty
};
```

## Share Types

`IZoomVideoSDKShareAction::getShareType()` returns a `ZoomVideoSDKShareType`. The values relevant to this guide are:

| Type | Description |
|------|-------------|
| `ZoomVideoSDKShareType_Normal` | Desktop/window share |
| `ZoomVideoSDKShareType_Camera` | Camera share (second camera) |

## Share Status Flow

```
User starts sharing
       │
       ▼
onUserShareStatusChanged (status = Start)
       │
       ├──► Subscribe to share canvas
       │
       ▼
[Share is active and visible]
       │
       ├──► User pauses share
       │         │
       │         ▼
       │    onUserShareStatusChanged (status = Pause)
       │         │
       │         ├──► Show "paused" UI (optional)
       │         │
       │         ▼
       │    [Share paused]
       │         │
       │         ├──► User resumes share
       │         │         │
       │         │         ▼
       │         │    onUserShareStatusChanged (status = Resume)
       │         │         │
       │         │         └──► Re-subscribe if needed
       │         │
       ▼         ▼
[Share continues...]
       │
       ▼
User stops sharing
       │
       ▼
onUserShareStatusChanged (status = Stop)
       │
       ├──► Unsubscribe from canvas
       ├──► Clear share window
       └──► Remove from tracking
```
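
The flow above can be sketched as a pure decision function, which is easy to unit test without a live session. `ShareStatus` is a hypothetical stand-in for `ZoomVideoSDKShareStatus`, and `ShareStep` and `NextStep` are illustrative names, not SDK APIs:

```cpp
#include <cassert>

// Hypothetical stand-in for ZoomVideoSDKShareStatus
enum class ShareStatus { Start, Pause, Resume, Stop };

// Hypothetical list of actions your app takes in response
enum class ShareStep {
    Nothing,
    Subscribe,
    ShowPausedUi,
    HidePausedUi,
    UnsubscribeAndClear,  // Unsubscribe, clear the window, stop tracking
    RemoveTracking        // Nothing to unsubscribe, only stop tracking
};

// Decides what to do from the new status and the current subscription state
ShareStep NextStep(ShareStatus status, bool isSubscribed) {
    switch (status) {
        case ShareStatus::Start:
            // Guard against subscribing twice
            return isSubscribed ? ShareStep::Nothing : ShareStep::Subscribe;
        case ShareStatus::Pause:
            // The subscription stays active while paused
            return isSubscribed ? ShareStep::ShowPausedUi : ShareStep::Nothing;
        case ShareStatus::Resume:
            // Re-subscribe only if there is no active subscription
            return isSubscribed ? ShareStep::HidePausedUi : ShareStep::Subscribe;
        case ShareStatus::Stop:
            return isSubscribed ? ShareStep::UnsubscribeAndClear
                                : ShareStep::RemoveTracking;
    }
    assert(false && "unhandled share status");
    return ShareStep::Nothing;
}
```

Keeping the decision separate from the SDK calls means the callback only maps the status, calls `NextStep`, and performs the returned step.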

## Best Practices

### 1. Always Use ShareAction from Callback

```cpp
// CORRECT
void onUserShareStatusChanged(..., IZoomVideoSDKShareAction* pShareAction) {
    pShareAction->getShareCanvas()->subscribeWithView(...);
}

// WRONG
user->GetShareCanvas()->subscribeWithView(...);
```

### 2. Track Subscriptions for Cleanup

```cpp
std::map<IZoomVideoSDKShareAction*, bool> subscribedShares_;

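// After a successful subscribe
subscribedShares_[pShareAction] = true;

// On session leave - unsubscribe each share, then clear the map
// (shareWindow_ is the window passed to subscribeWithView)
for (auto& pair : subscribedShares_) {
    if (IZoomVideoSDKCanvas* canvas = pair.first->getShareCanvas()) {
        canvas->unSubscribeWithView(shareWindow_);
    }
}
subscribedShares_.clear();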
```
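
An alternative is to tie the unsubscribe call to a destructor (RAII), so removing an entry from the map always unsubscribes it. A minimal sketch; `MockCanvas` and `MockShareAction` are hypothetical stand-ins with simplified signatures (no aspect argument, `bool` instead of `ZoomVideoSDKErrors`), and `ScopedShareSubscription` and `ShareTracker` are illustrative helpers:

```cpp
#include <cassert>
#include <map>
#include <memory>
#include <set>

// Hypothetical stand-ins with simplified signatures, not the SDK's
struct MockCanvas {
    std::set<void*> views;  // Windows currently subscribed
    bool subscribeWithView(void* view) { return views.insert(view).second; }
    void unSubscribeWithView(void* view) { views.erase(view); }
};
struct MockShareAction {
    MockCanvas canvas;
    MockCanvas* getShareCanvas() { return &canvas; }
};

// Owns one successful subscription and unsubscribes on destruction
class ScopedShareSubscription {
public:
    ScopedShareSubscription(MockShareAction* action, void* view)
        : action_(action), view_(view) {}
    ~ScopedShareSubscription() {
        if (MockCanvas* canvas = action_->getShareCanvas()) {
            canvas->unSubscribeWithView(view_);
        }
    }
    ScopedShareSubscription(const ScopedShareSubscription&) = delete;
    ScopedShareSubscription& operator=(const ScopedShareSubscription&) = delete;

private:
    MockShareAction* action_;
    void* view_;
};

class ShareTracker {
public:
    // Start or Resume: returns true if the share is subscribed afterwards
    bool Subscribe(MockShareAction* action, void* view) {
        assert(action != nullptr);
        if (subs_.count(action) > 0) return true;  // Already subscribed
        MockCanvas* canvas = action->getShareCanvas();
        if (!canvas || !canvas->subscribeWithView(view)) return false;
        subs_.emplace(action,
                      std::make_unique<ScopedShareSubscription>(action, view));
        return true;
    }

    // Stop: erasing the entry runs the destructor, which unsubscribes
    void Unsubscribe(MockShareAction* action) { subs_.erase(action); }

    // Session leave: unsubscribes every remaining share
    void Clear() { subs_.clear(); }

private:
    std::map<MockShareAction*, std::unique_ptr<ScopedShareSubscription>> subs_;
};
```

The destructor dereferences the stored action pointer, so call `Clear()` while those pointers are still valid rather than relying on the tracker being destroyed later.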

### 3. Don't Subscribe to Your Own Share

```cpp
IZoomVideoSDKUser* myself = session->getMyself();
if (pUser == myself) {
    return;  // Don't subscribe to our own share
}
```

### 4. Handle All Share Statuses

```cpp
switch (status) {
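    case ZoomVideoSDKShareStatus_Start:   // New share started
    case ZoomVideoSDKShareStatus_Resume:  // Paused share resumed
        // Subscribe if not already subscribed
        break;
    case ZoomVideoSDKShareStatus_Pause:   // Share temporarily paused
        break;                            // Keep the subscription
    case ZoomVideoSDKShareStatus_Stop:    // Share ended
        break;                            // Unsubscribe and stop tracking first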
}
```

### 5. Use Appropriate Aspect Ratio

```cpp
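// For screen share - show all content (letterbox, no crop)
ZoomVideoSDKVideoAspect aspect = ZoomVideoSDKVideoAspect_Original;

// For camera share - fill the window (may crop edges)
if (pShareAction->getShareType() == ZoomVideoSDKShareType_Camera) {
    aspect = ZoomVideoSDKVideoAspect_PanAndScan;
}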
```
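
The SDK does this scaling for you with the Canvas API, but the geometry shows why cropping hurts screen content. A minimal sketch of generic centered letterbox and fill scaling (not the SDK's actual renderer); `DrawRect` and `ComputeDrawRect` are hypothetical names:

```cpp
#include <algorithm>
#include <cassert>
#include <cmath>

// Hypothetical result type: where the frame lands, in window coordinates.
// Negative x or y means that part of the frame is cropped.
struct DrawRect {
    int x, y, width, height;
};

// fill = false: fit the whole frame (letterbox); fill = true: cover the window
DrawRect ComputeDrawRect(int srcW, int srcH, int winW, int winH, bool fill) {
    assert(srcW > 0 && srcH > 0);
    const double scaleX = static_cast<double>(winW) / srcW;
    const double scaleY = static_cast<double>(winH) / srcH;

    // The smaller factor keeps everything visible, the larger one fills
    const double scale = fill ? std::max(scaleX, scaleY)
                              : std::min(scaleX, scaleY);

    const int width = static_cast<int>(std::lround(srcW * scale));
    const int height = static_cast<int>(std::lround(srcH * scale));

    // Center the scaled frame in the window
    return DrawRect{(winW - width) / 2, (winH - height) / 2, width, height};
}
```

For a 1920x1080 share in a 960x720 window, letterboxing draws 960x540 with 90-pixel bars above and below. Filling draws 1280x720 and crops 160 pixels on each side, hiding 25% of the width, which on a desktop share can mean menus or text.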

## Common Issues

| Issue | Cause | Solution |
|-------|-------|----------|
| Share not visible | Using `user->GetShareCanvas()` | Use `pShareAction->getShareCanvas()` from callback |
| Multiple shares not handled | Not tracking subscriptions per share action | Use a map keyed by `IZoomVideoSDKShareAction*` |
| Share doesn't update | Not handling the Resume status | Subscribe on both Start and Resume (skip if already subscribed) |
| Crash on session leave | Not unsubscribing | Call `unSubscribeWithView` for each tracked share before cleanup |
| Own share is displayed | Not filtering out the local user | Skip the share when `pUser == session->getMyself()` |

## Related Documentation

- **[Video Rendering](video-rendering.md)** - Video subscription (different pattern)
- **[SDK Architecture Pattern](../concepts/sdk-architecture-pattern.md)** - Universal pattern
- **[Singleton Hierarchy](../concepts/singleton-hierarchy.md)** - SDK navigation
- **[Delegate Methods](../references/delegate-methods.md)** - All callback methods

---

**Key Takeaway**: Always get the share canvas from `IZoomVideoSDKShareAction*` in the callback, never from the user object directly.
