# Send Raw Audio

Complete working code for sending custom audio as a virtual microphone.

**Official Sample**: `VSDK_sendRawAudio` in [videosdk-windows-rawdata-sample](https://github.com/zoom/videosdk-windows-rawdata-sample)

---

## Overview

Inject custom audio into your session. Use cases:
- Virtual microphone with custom content
- Text-to-speech output
- Pre-recorded audio playback
- Audio effects/processing pipeline

```
┌─────────────────────────────────────────────────────────────────┐
│                    AUDIO INJECTION FLOW                         │
├─────────────────────────────────────────────────────────────────┤
│  Your Audio Source (file, TTS, generated)                       │
│       ↓                                                         │
│  PCM format (16-bit, 32000 Hz)                                  │
│       ↓                                                         │
│  IZoomVideoSDKVirtualAudioMic::onMicInitialize()                │
│       ↓                                                         │
│  IZoomVideoSDKAudioSender::send()                               │
│       ↓                                                         │
│  Participants hear your custom audio                            │
└─────────────────────────────────────────────────────────────────┘
```

---

## Audio Format Requirements

| Property | Value |
|----------|-------|
| Format | PCM (uncompressed) |
| Sample Rate | 32000 Hz (required) |
| Bit Depth | 16-bit signed |
| Channels | Mono (1) |
| Byte Order | Little-endian |

**Important**: The SDK requires a sample rate of exactly 32000 Hz. Resample any other source before sending it.
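
Generated audio often arrives as floating-point samples rather than in the format above. This is a minimal sketch of the conversion, assuming interleaved `float` input in [-1.0, 1.0] that is already at 32000 Hz. `ToMonoS16LE` is a hypothetical helper, not part of the SDK.

```cpp
#include <cassert>
#include <cmath>
#include <cstddef>
#include <cstdint>
#include <vector>

// Hypothetical helper (not an SDK call).
// Assumes interleaved float samples in [-1.0, 1.0], already at 32000 Hz.
std::vector<char> ToMonoS16LE(const std::vector<float>& interleaved, int channels) {
    assert(channels > 0);
    const std::size_t frames = interleaved.size() / channels;

    std::vector<char> out;
    out.reserve(frames * 2);  // 2 bytes per mono sample

    for (std::size_t f = 0; f < frames; ++f) {
        // Downmix to mono by averaging the channels of one frame
        float sum = 0.0f;
        for (int c = 0; c < channels; ++c) {
            sum += interleaved[f * channels + c];
        }
        float mono = sum / channels;

        // Clip so the scaled value fits in 16 bits
        if (mono > 1.0f) mono = 1.0f;
        if (mono < -1.0f) mono = -1.0f;

        const auto sample = static_cast<std::int16_t>(std::lround(mono * 32767.0f));
        const auto bits = static_cast<std::uint16_t>(sample);

        // Little-endian: low byte first
        out.push_back(static_cast<char>(bits & 0xFF));
        out.push_back(static_cast<char>(bits >> 8));
    }
    return out;
}
```

Writing the two bytes explicitly keeps the output little-endian regardless of the host CPU.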

---

## Complete Working Code

### VirtualMic.h

```cpp
#pragma once
#include <windows.h>
#include <thread>
#include <atomic>
#include <fstream>
#include <string>
#include "zoom_video_sdk_interface.h"

USING_ZOOM_VIDEO_SDK_NAMESPACE

class VirtualMic : public IZoomVideoSDKVirtualAudioMic {
public:
    VirtualMic();
    ~VirtualMic();
    
    // Set the raw PCM source file (16-bit, 32000 Hz, mono); call before sending starts
    void SetAudioFile(const std::string& pcmFile);
    
    // IZoomVideoSDKVirtualAudioMic interface
    void onMicInitialize(IZoomVideoSDKAudioSender* sender) override;
    void onMicStartSend() override;
    void onMicStopSend() override;
    void onMicUninitialized() override;
    
private:
    void SendLoop();
    void GenerateSineWave(char* buffer, int samples, int frequency);
    
    IZoomVideoSDKAudioSender* m_sender;
    std::thread m_sendThread;
    std::atomic<bool> m_sending;
    std::string m_audioFile;
    std::ifstream m_fileStream;
    
    static const int SAMPLE_RATE = 32000;
    static const int CHANNELS = 1;
    static const int BITS_PER_SAMPLE = 16;
};
```

### VirtualMic.cpp

```cpp
#include "VirtualMic.h"
#include <iostream>
#include <chrono>
#include <cmath>

VirtualMic::VirtualMic()
    : m_sender(nullptr)
    , m_sending(false) {
}

VirtualMic::~VirtualMic() {
    m_sending = false;
    if (m_sendThread.joinable()) {
        m_sendThread.join();
    }
}

void VirtualMic::SetAudioFile(const std::string& pcmFile) {
    m_audioFile = pcmFile;
}

void VirtualMic::onMicInitialize(IZoomVideoSDKAudioSender* sender) {
    std::cout << "VirtualMic initialized" << std::endl;
    m_sender = sender;
}

void VirtualMic::onMicStartSend() {
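    std::cout << "VirtualMic start sending" << std::endl;
    
    // Assigning to a joinable std::thread calls std::terminate, so ignore repeat starts
    if (m_sendThread.joinable()) {
        return;
    }
    
    // Open audio file if specified; SendLoop falls back to a test tone if this fails
    if (!m_audioFile.empty()) {
        m_fileStream.open(m_audioFile, std::ios::binary);
        if (!m_fileStream.is_open()) {
            std::cerr << "Failed to open: " << m_audioFile << std::endl;
        }
    }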
    
    m_sending = true;
    m_sendThread = std::thread(&VirtualMic::SendLoop, this);
}

void VirtualMic::onMicStopSend() {
    std::cout << "VirtualMic stop sending" << std::endl;
    m_sending = false;
    if (m_sendThread.joinable()) {
        m_sendThread.join();
    }
    
    if (m_fileStream.is_open()) {
        m_fileStream.close();
    }
}

void VirtualMic::onMicUninitialized() {
    std::cout << "VirtualMic uninitialized" << std::endl;
    onMicStopSend();  // Join the send thread before clearing the pointer it uses
    m_sender = nullptr;
}

void VirtualMic::SendLoop() {
    // Send 20ms chunks (640 samples at 32000 Hz)
    const int SAMPLES_PER_CHUNK = 640;
    const int BYTES_PER_CHUNK = SAMPLES_PER_CHUNK * sizeof(short);
    
    char* buffer = new char[BYTES_PER_CHUNK];
    int sampleOffset = 0;
    
    auto chunkInterval = std::chrono::milliseconds(20);
    
    while (m_sending && m_sender) {
        auto startTime = std::chrono::steady_clock::now();
        
        bool hasData = false;
        
        // Read from file or generate tone
        if (m_fileStream.is_open() && m_fileStream.good()) {
            m_fileStream.read(buffer, BYTES_PER_CHUNK);
            hasData = m_fileStream.gcount() > 0;
            
            // Loop file
            if (!hasData) {
                m_fileStream.clear();
                m_fileStream.seekg(0);
                m_fileStream.read(buffer, BYTES_PER_CHUNK);
                hasData = m_fileStream.gcount() > 0;
            }
        } else {
            // Generate 440 Hz sine wave (A4 note)
            GenerateSineWave(buffer, SAMPLES_PER_CHUNK, 440);
            sampleOffset += SAMPLES_PER_CHUNK;
            hasData = true;
        }
        
        if (hasData) {
            // Send audio chunk
            ZoomVideoSDKErrors err = m_sender->send(
                buffer,
                BYTES_PER_CHUNK,
                SAMPLE_RATE
            );
            
            if (err != ZoomVideoSDKErrors_Success) {
                std::cout << "Audio send error: " << err << std::endl;
            }
        }
        
        // Maintain timing
        auto elapsed = std::chrono::steady_clock::now() - startTime;
        auto sleepTime = chunkInterval - elapsed;
        if (sleepTime.count() > 0) {
            std::this_thread::sleep_for(sleepTime);
        }
    }
    
    delete[] buffer;
}

void VirtualMic::GenerateSineWave(char* buffer, int samples, int frequency) {
    short* samples16 = reinterpret_cast<short*>(buffer);
    static int phase = 0;
    
    const double amplitude = 16000;  // ~50% volume
    const double twoPi = 2.0 * 3.14159265358979323846;
    
    for (int i = 0; i < samples; i++) {
        double t = (double)(phase + i) / SAMPLE_RATE;
        double value = amplitude * sin(twoPi * frequency * t);
        samples16[i] = (short)value;
    }
    
    phase += samples;
}
```

### Registering the Virtual Mic

```cpp
void StartVirtualMic() {
    IZoomVideoSDKAudioHelper* audioHelper = sdk->getAudioHelper();
    if (!audioHelper) return;
    
    // Create virtual mic
    VirtualMic* virtualMic = new VirtualMic();
    
    // Optional: set audio file
    // virtualMic->SetAudioFile("audio.pcm");
    
    // Set as audio source
    ZoomVideoSDKErrors err = audioHelper->setExternalAudioSource(virtualMic);
    if (err != ZoomVideoSDKErrors_Success) {
        std::cout << "setExternalAudioSource failed: " << err << std::endl;
        return;
    }
    
    // Start audio (this triggers onMicStartSend)
    audioHelper->startAudio();
}
```

---

## Audio File Preparation

### Convert WAV to PCM

```cmd
ffmpeg -i input.wav -f s16le -ar 32000 -ac 1 output.pcm
```

### Convert MP3 to PCM

```cmd
ffmpeg -i input.mp3 -f s16le -ar 32000 -ac 1 output.pcm
```

### Key FFmpeg Flags

| Flag | Description |
|------|-------------|
| `-f s16le` | 16-bit signed little-endian PCM |
| `-ar 32000` | Sample rate 32000 Hz (required!) |
| `-ac 1` | Mono channel |
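
Raw PCM has no header, so the file size is the easiest sanity check: at these settings one second is 32000 × 2 = 64000 bytes. The sketch below assumes the file was produced with the flags above; `ReadAllBytes` and `InspectPcm` are hypothetical helpers, not SDK or FFmpeg functions.

```cpp
#include <cassert>
#include <cstring>
#include <fstream>
#include <iterator>
#include <string>
#include <vector>

// Hypothetical helper: returns an empty vector if the file cannot be opened.
std::vector<char> ReadAllBytes(const std::string& path) {
    std::ifstream in(path, std::ios::binary);
    if (!in) return {};
    return std::vector<char>(std::istreambuf_iterator<char>(in),
                             std::istreambuf_iterator<char>());
}

// Hypothetical helper. Assumes s16le, 32000 Hz, mono.
// Returns false for data that is clearly not usable; otherwise writes the duration.
bool InspectPcm(const std::vector<char>& bytes, double* seconds) {
    assert(seconds != nullptr);

    // Every sample is 2 bytes, so the size must be even and non-zero
    if (bytes.empty() || bytes.size() % 2 != 0) return false;

    // A leading "RIFF" tag suggests a WAV container rather than raw PCM
    if (bytes.size() >= 4 && std::memcmp(bytes.data(), "RIFF", 4) == 0) return false;

    *seconds = static_cast<double>(bytes.size()) / (32000.0 * 2.0);
    return true;
}
```

If the reported duration differs from the source clip, the sample rate or channel count probably does not match.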

---

## IZoomVideoSDKAudioSender::send()

```cpp
ZoomVideoSDKErrors send(
    char* data,           // PCM audio buffer
    unsigned int length,  // Buffer size in bytes
    int sampleRate        // Must be 32000
);
```

**Timing**: Send one chunk every 20ms. At 32000 Hz mono, that is 32000 × 0.020 = 640 samples, or 640 × 2 = 1280 bytes.
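
When the audio is already in memory (a finished TTS clip, for example), one way to honor that chunk size is to split the buffer up front. This sketch assumes 16-bit mono PCM at 32000 Hz and pads the last chunk with silence; `SplitIntoChunks` and the `k`-prefixed constants are hypothetical names.

```cpp
#include <cassert>
#include <cstddef>
#include <cstring>
#include <utility>
#include <vector>

// Hypothetical constants matching the format table
constexpr std::size_t kSampleRate = 32000;
constexpr std::size_t kChunkMs = 20;
constexpr std::size_t kBytesPerSample = 2;
constexpr std::size_t kChunkBytes = kSampleRate * kChunkMs / 1000 * kBytesPerSample;
static_assert(kChunkBytes == 1280, "20ms at 32000 Hz mono is 1280 bytes");

// Hypothetical helper: every returned chunk is exactly kChunkBytes long.
std::vector<std::vector<char>> SplitIntoChunks(const std::vector<char>& pcm) {
    assert(pcm.size() % kBytesPerSample == 0);  // Whole samples only

    std::vector<std::vector<char>> chunks;
    for (std::size_t offset = 0; offset < pcm.size(); offset += kChunkBytes) {
        const std::size_t remaining = pcm.size() - offset;
        const std::size_t count = remaining < kChunkBytes ? remaining : kChunkBytes;

        std::vector<char> chunk(kChunkBytes, 0);  // Zero bytes are silence
        std::memcpy(chunk.data(), pcm.data() + offset, count);
        chunks.push_back(std::move(chunk));
    }
    return chunks;
}
```

Each chunk's `data()` and `size()` can then be passed to `send()`, one chunk per 20ms tick.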

---

## Common Issues

### No Audio Output

**Cause**: `startAudio()` was not called after setting the audio source

**Fix**:
```cpp
audioHelper->setExternalAudioSource(virtualMic);
audioHelper->startAudio();  // Required!
```

### Audio is Choppy

**Cause**: Inconsistent send timing

**Fix**: Use precise 20ms intervals:
```cpp
auto chunkInterval = std::chrono::milliseconds(20);
// ... send chunk ...
auto elapsed = std::chrono::steady_clock::now() - startTime;
std::this_thread::sleep_for(chunkInterval - elapsed);
```

### Wrong Sample Rate

**Cause**: Using 44100 Hz instead of 32000 Hz. A 44100 Hz file sent as 32000 Hz plays slower and at a lower pitch.

**Fix**: Always use 32000 Hz:
```cmd
ffmpeg -ar 32000 ...  # Not 44100!
```
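
For audio produced at runtime, where a separate FFmpeg step is not practical, the conversion can happen in code. This is a minimal linear-interpolation sketch, assuming 16-bit mono input; `ResampleTo32k` is a hypothetical helper. It has no low-pass filter, so content above 16 kHz will alias when downsampling.

```cpp
#include <cassert>
#include <cmath>
#include <cstddef>
#include <cstdint>
#include <vector>

// Hypothetical helper: linear interpolation, no anti-aliasing filter.
std::vector<std::int16_t> ResampleTo32k(const std::vector<std::int16_t>& in, int inRate) {
    assert(inRate > 0);
    const int outRate = 32000;
    if (in.empty()) return {};

    // Same duration at the new rate (rounded down)
    const std::size_t outCount = static_cast<std::size_t>(
        static_cast<std::uint64_t>(in.size()) * outRate / inRate);

    std::vector<std::int16_t> out(outCount);
    for (std::size_t i = 0; i < outCount; ++i) {
        // Fractional position of this output sample in the input
        const double pos = static_cast<double>(i) * inRate / outRate;
        const std::size_t idx = static_cast<std::size_t>(pos);
        const double frac = pos - static_cast<double>(idx);

        // Hold the last sample when there is no right-hand neighbor
        const std::size_t next = idx + 1 < in.size() ? idx + 1 : idx;
        const double value = in[idx] * (1.0 - frac) + in[next] * frac;
        out[i] = static_cast<std::int16_t>(std::lround(value));
    }
    return out;
}
```

This works on a whole clip at once. For music or streamed input, a dedicated resampling library is likely the better choice.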

### Audio Too Loud/Quiet

**Cause**: PCM amplitude is too high (clipping) or too low for the 16-bit range

**Fix**: Keep peaks within ±32767, ideally with some headroom:
```cpp
const double amplitude = 16000;  // ~50% of full scale
```
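
That constant only covers the generated tone. For recorded audio, one option is peak normalization: scale the clip so its loudest sample lands on a chosen level. A minimal sketch, assuming the whole clip is in memory as 16-bit samples; `NormalizePeak` is a hypothetical helper.

```cpp
#include <cassert>
#include <cmath>
#include <cstdint>
#include <cstdlib>
#include <vector>

// Hypothetical helper: scales in place so the largest magnitude equals targetPeak.
void NormalizePeak(std::vector<std::int16_t>& samples, int targetPeak) {
    assert(targetPeak > 0 && targetPeak <= 32767);

    // Widen to int first, because |-32768| does not fit in 16 bits
    int peak = 0;
    for (std::int16_t s : samples) {
        const int magnitude = std::abs(static_cast<int>(s));
        if (magnitude > peak) peak = magnitude;
    }
    if (peak == 0) return;  // Silence: nothing to scale

    const double gain = static_cast<double>(targetPeak) / peak;
    for (std::int16_t& s : samples) {
        s = static_cast<std::int16_t>(std::lround(s * gain));
    }
}
```

Normalize the whole clip once rather than each 20ms chunk; a per-chunk gain changes constantly and makes the volume pump.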

---

## Related Documentation

- [Raw Audio Capture](raw-audio-capture.md) - Capture audio
- [Send Raw Video](send-raw-video.md) - Video injection
- [Session Join Pattern](session-join-pattern.md) - Audio setup
- [API Reference](../references/windows-reference.md) - Method signatures
