# Send Raw Video

Complete working code for sending custom video as a virtual camera.

**Official Sample**: `VSDK_sendRawVideo` in [videosdk-windows-rawdata-sample](https://github.com/zoom/videosdk-windows-rawdata-sample)

---

## Overview

Inject custom video frames into your session. Use cases:
- Virtual camera with custom content
- Video filters/effects
- Pre-recorded video playback
- Computer-generated graphics

```
┌─────────────────────────────────────────────────────────────────┐
│                    VIDEO INJECTION FLOW                         │
├─────────────────────────────────────────────────────────────────┤
│  Your Video Source (file, camera, generated)                    │
│       ↓                                                         │
│  Convert to YUV420 (I420)                                       │
│       ↓                                                         │
│  IZoomVideoSDKVideoSource::onInitialize()                       │
│       ↓                                                         │
│  IZoomVideoSDKVideoSender::sendVideoFrame()                     │
│       ↓                                                         │
│  Participants see your custom video                             │
└─────────────────────────────────────────────────────────────────┘
```

---

## Video Format Requirements

| Property | Value |
|----------|-------|
| Format | YUV420 (I420) planar |
| Color Space | YUV (not RGB) |
| Supported Resolutions | 90p, 180p, 360p, 720p, 1080p |
| Frame Rate | Up to 30 fps |
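
I420 stores a full-resolution Y plane followed by U and V planes at half width and half height. A minimal sketch of the resulting buffer sizes, assuming even dimensions and no row padding; `I420Layout` and `ComputeI420Layout` are hypothetical helpers, not SDK types.

```cpp
#include <cassert>
#include <cstddef>

// Hypothetical helper type (not part of the SDK)
struct I420Layout {
    std::size_t ySize;      // Bytes in the Y plane
    std::size_t uvSize;     // Bytes in each of the U and V planes
    std::size_t frameSize;  // Y + U + V
};

// Assumes even dimensions and tightly packed rows (no stride padding)
I420Layout ComputeI420Layout(int width, int height) {
    assert(width > 0 && height > 0 && width % 2 == 0 && height % 2 == 0);
    const std::size_t ySize = static_cast<std::size_t>(width) * height;
    const std::size_t uvSize = static_cast<std::size_t>(width / 2) * (height / 2);
    return {ySize, uvSize, ySize + 2 * uvSize};
}
```

A 1280x720 frame needs 921,600 bytes for Y and 230,400 bytes each for U and V: 1,382,400 bytes in total, or 1.5 bytes per pixel.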

---

## Complete Working Code

### VideoSource.h

```cpp
#pragma once
#include <windows.h>
#include <thread>
#include <atomic>
#include "zoom_video_sdk_interface.h"

USING_ZOOM_VIDEO_SDK_NAMESPACE

class VideoSource : public IZoomVideoSDKVideoSource {
public:
    VideoSource();
    ~VideoSource();
    
    // IZoomVideoSDKVideoSource interface
    void onInitialize(IZoomVideoSDKVideoSender* sender,
                      IVideoSDKVector<VideoSourceCapability>* support_cap_list,
                      VideoSourceCapability& suggest_cap) override;
    void onPropertyChange(IVideoSDKVector<VideoSourceCapability>* support_cap_list,
                          VideoSourceCapability suggest_cap) override;
    void onStartSend() override;
    void onStopSend() override;
    void onUninitialized() override;
    
private:
    void SendLoop();
    void GenerateTestFrame(char* yBuffer, char* uBuffer, char* vBuffer,
                           int width, int height, int frameNum);
    
    IZoomVideoSDKVideoSender* m_sender;
    std::thread m_sendThread;
    std::atomic<bool> m_sending;
    int m_width;
    int m_height;
    int m_fps;
};
```

### VideoSource.cpp

```cpp
#include "VideoSource.h"
#include <iostream>
#include <chrono>

VideoSource::VideoSource()
    : m_sender(nullptr)
    , m_sending(false)
    , m_width(1280)
    , m_height(720)
    , m_fps(30) {
}

VideoSource::~VideoSource() {
    m_sending = false;
    if (m_sendThread.joinable()) {
        m_sendThread.join();
    }
}

void VideoSource::onInitialize(IZoomVideoSDKVideoSender* sender,
                                IVideoSDKVector<VideoSourceCapability>* support_cap_list,
                                VideoSourceCapability& suggest_cap) {
    std::cout << "VideoSource initialized" << std::endl;
    m_sender = sender;
    
    // Use suggested capability
    m_width = suggest_cap.width;
    m_height = suggest_cap.height;
    m_fps = suggest_cap.frame;
    
    std::cout << "Resolution: " << m_width << "x" << m_height 
              << " @ " << m_fps << " fps" << std::endl;
}

void VideoSource::onPropertyChange(IVideoSDKVector<VideoSourceCapability>* support_cap_list,
                                    VideoSourceCapability suggest_cap) {
    std::cout << "Property changed: " << suggest_cap.width << "x" 
              << suggest_cap.height << std::endl;
    m_width = suggest_cap.width;
    m_height = suggest_cap.height;
    m_fps = suggest_cap.frame;
}

void VideoSource::onStartSend() {
    std::cout << "Start sending video" << std::endl;
    m_sending = true;
    m_sendThread = std::thread(&VideoSource::SendLoop, this);
}

void VideoSource::onStopSend() {
    std::cout << "Stop sending video" << std::endl;
    m_sending = false;
    if (m_sendThread.joinable()) {
        m_sendThread.join();
    }
}

void VideoSource::onUninitialized() {
    std::cout << "VideoSource uninitialized" << std::endl;
    m_sender = nullptr;
}

void VideoSource::SendLoop() {
    int frameNum = 0;
    auto frameInterval = std::chrono::milliseconds(1000 / m_fps);
    
    // Allocate YUV buffers
    size_t ySize = m_width * m_height;
    size_t uvSize = ySize / 4;
    
    char* yBuffer = new char[ySize];
    char* uBuffer = new char[uvSize];
    char* vBuffer = new char[uvSize];
    
    while (m_sending && m_sender) {
        auto startTime = std::chrono::steady_clock::now();
        
        // Generate or load frame
        GenerateTestFrame(yBuffer, uBuffer, vBuffer, m_width, m_height, frameNum);
        
        // Send frame
        ZoomVideoSDKErrors err = m_sender->sendVideoFrame(
            yBuffer,
            uBuffer,
            vBuffer,
            m_width,
            m_height,
            ySize,
            0  // rotation
        );
        
        if (err != ZoomVideoSDKErrors_Success) {
            std::cout << "sendVideoFrame error: " << err << std::endl;
        }
        
        frameNum++;
        
        // Maintain frame rate
        auto elapsed = std::chrono::steady_clock::now() - startTime;
        auto sleepTime = frameInterval - elapsed;
        if (sleepTime.count() > 0) {
            std::this_thread::sleep_for(sleepTime);
        }
    }
    
    delete[] yBuffer;
    delete[] uBuffer;
    delete[] vBuffer;
    
    std::cout << "Sent " << frameNum << " frames" << std::endl;
}

void VideoSource::GenerateTestFrame(char* yBuffer, char* uBuffer, char* vBuffer,
                                     int width, int height, int frameNum) {
    // Generate a simple color gradient that changes over time
    int colorShift = frameNum % 256;
    
    // Y plane (brightness)
    for (int y = 0; y < height; y++) {
        for (int x = 0; x < width; x++) {
            // Gradient pattern
            int brightness = ((x + colorShift) % 256);
            yBuffer[y * width + x] = (char)brightness;
        }
    }
    
    // U and V planes (color)
    int uvWidth = width / 2;
    int uvHeight = height / 2;
    
    for (int y = 0; y < uvHeight; y++) {
        for (int x = 0; x < uvWidth; x++) {
            int index = y * uvWidth + x;
            uBuffer[index] = (char)(128 + (colorShift / 2));  // Blue tint
            vBuffer[index] = (char)(128 - (colorShift / 2));  // Red tint
        }
    }
}
```
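
The class above always adopts `suggest_cap` and ignores `support_cap_list`. If your content has a fixed size, you may prefer the largest supported resolution that needs no upscaling. A minimal sketch, assuming the list has been copied into a `std::vector`; `Capability` is a hypothetical stand-in for `VideoSourceCapability`, and `ChooseCapability` is not an SDK function.

```cpp
#include <cassert>
#include <vector>

// Hypothetical stand-in for VideoSourceCapability
struct Capability {
    int width;
    int height;
    int frame;
};

// Hypothetical helper: returns the largest supported capability that fits
// the source content, or the suggestion if none fits
Capability ChooseCapability(const std::vector<Capability>& supported,
                            const Capability& suggested,
                            int sourceWidth, int sourceHeight) {
    assert(sourceWidth > 0 && sourceHeight > 0);
    const Capability* best = nullptr;
    for (const Capability& cap : supported) {
        // Skip sizes that would require upscaling the source
        if (cap.width > sourceWidth || cap.height > sourceHeight) continue;
        if (!best || cap.width * cap.height > best->width * best->height) {
            best = &cap;
        }
    }
    return best ? *best : suggested;
}
```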

### Registering the Video Source

```cpp
void StartVirtualCamera() {
    IZoomVideoSDKVideoHelper* videoHelper = sdk->getVideoHelper();
    if (!videoHelper) return;
    
    // Create and set video source
    VideoSource* videoSource = new VideoSource();
    
    ZoomVideoSDKErrors err = videoHelper->setExternalVideoSource(videoSource);
    if (err != ZoomVideoSDKErrors_Success) {
        std::cout << "setExternalVideoSource failed: " << err << std::endl;
        return;
    }
    
    // Start video (this triggers onStartSend)
    videoHelper->startVideo();
}

void StopVirtualCamera() {
    IZoomVideoSDKVideoHelper* videoHelper = sdk->getVideoHelper();
    if (videoHelper) {
        videoHelper->stopVideo();
    }
}
```

---

## Loading Video from File

### Read YUV File

```cpp
bool LoadYUVFrame(const std::string& filename, int frameIndex,
                  char* yBuffer, char* uBuffer, char* vBuffer,
                  int width, int height) {
    std::ifstream file(filename, std::ios::binary);
    if (!file.is_open()) return false;
    
    size_t ySize = width * height;
    size_t uvSize = ySize / 4;
    size_t frameSize = ySize + uvSize * 2;
    
    // Seek to frame
    file.seekg(frameIndex * frameSize);
    
    // Read YUV planes
    file.read(yBuffer, ySize);
    file.read(uBuffer, uvSize);
    file.read(vBuffer, uvSize);
    
    return file.good();
}
```
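
`LoadYUVFrame` returns `false` once `frameIndex` passes the end of the file, so continuous playback needs the index to wrap. A minimal sketch, assuming a headerless I420 file with a fixed resolution; both helpers are hypothetical.

```cpp
#include <cassert>
#include <cstdint>

// Hypothetical helper: number of complete frames in a raw I420 file.
// Integer division discards a trailing partial frame.
std::uint64_t CountYUVFrames(std::uint64_t fileBytes, int width, int height) {
    assert(width > 0 && height > 0);
    const std::uint64_t frameSize =
        static_cast<std::uint64_t>(width) * height * 3 / 2;
    return fileBytes / frameSize;
}

// Hypothetical helper: maps an ever-increasing counter onto [0, frameCount)
int LoopedFrameIndex(std::uint64_t frameNum, std::uint64_t frameCount) {
    assert(frameCount > 0);
    return static_cast<int>(frameNum % frameCount);
}
```

Compute the count once (for example from `std::filesystem::file_size` in C++17), then pass `LoopedFrameIndex(frameNum, count)` as `frameIndex` on each iteration of the send loop.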

### Convert RGB to YUV

```cpp
void RGBToYUV420(unsigned char* rgb, char* yBuffer, char* uBuffer, char* vBuffer,
                  int width, int height) {
    for (int y = 0; y < height; y++) {
        for (int x = 0; x < width; x++) {
            int rgbIndex = (y * width + x) * 3;
            int R = rgb[rgbIndex + 2];  // BGR order
            int G = rgb[rgbIndex + 1];
            int B = rgb[rgbIndex + 0];
            
            // RGB to YUV conversion (BT.601)
            int Y = ((66 * R + 129 * G + 25 * B + 128) >> 8) + 16;
            
            yBuffer[y * width + x] = (char)Y;
            
            // U and V at quarter resolution
            if (y % 2 == 0 && x % 2 == 0) {
                int uvIndex = (y / 2) * (width / 2) + (x / 2);
                int U = ((-38 * R - 74 * G + 112 * B + 128) >> 8) + 128;
                int V = ((112 * R - 94 * G - 18 * B + 128) >> 8) + 128;
                
                uBuffer[uvIndex] = (char)U;
                vBuffer[uvIndex] = (char)V;
            }
        }
    }
}
```
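
The converter above takes chroma from only one pixel in each 2x2 block, which can cause color fringing on sharp edges such as text. One alternative is to average all four pixels first. A minimal sketch using the same BT.601 coefficients and BGR input, assuming even dimensions; `AverageChromaBGR` is a hypothetical name.

```cpp
#include <cassert>

// Hypothetical helper: fills only the U and V planes, averaging each 2x2 block
void AverageChromaBGR(const unsigned char* bgr, char* uBuffer, char* vBuffer,
                      int width, int height) {
    assert(width % 2 == 0 && height % 2 == 0);
    for (int y = 0; y < height; y += 2) {
        for (int x = 0; x < width; x += 2) {
            int sumR = 0, sumG = 0, sumB = 0;
            for (int dy = 0; dy < 2; dy++) {
                for (int dx = 0; dx < 2; dx++) {
                    const unsigned char* p = bgr + ((y + dy) * width + (x + dx)) * 3;
                    sumB += p[0];
                    sumG += p[1];
                    sumR += p[2];
                }
            }
            // Adding 2 before dividing by 4 rounds to the nearest integer
            const int R = (sumR + 2) / 4;
            const int G = (sumG + 2) / 4;
            const int B = (sumB + 2) / 4;

            const int uvIndex = (y / 2) * (width / 2) + (x / 2);
            uBuffer[uvIndex] = (char)(((-38 * R - 74 * G + 112 * B + 128) >> 8) + 128);
            vBuffer[uvIndex] = (char)(((112 * R - 94 * G - 18 * B + 128) >> 8) + 128);
        }
    }
}
```

The Y plane is unaffected, so compute it per pixel as before.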

---

## sendVideoFrame Parameters

```cpp
ZoomVideoSDKErrors sendVideoFrame(
    char* frameBuffer,     // Y plane or full frame
    char* uBuffer,         // U plane (can be nullptr for NV12)
    char* vBuffer,         // V plane (can be nullptr for NV12)
    int width,             // Frame width
    int height,            // Frame height
    int frameLength,       // Y plane size (width * height)
    int rotation           // 0, 90, 180, 270
);
```
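
When `frameBuffer` must hold the full frame rather than only the Y plane, the three planes have to be contiguous. A minimal sketch of that packing, assuming I420 order (Y, then U, then V), even dimensions, and no row padding; `PackI420` is a hypothetical helper.

```cpp
#include <cassert>
#include <cstddef>
#include <vector>

// Hypothetical helper: copies separate planes into one contiguous I420 buffer
std::vector<char> PackI420(const char* yBuffer, const char* uBuffer,
                           const char* vBuffer, int width, int height) {
    assert(width % 2 == 0 && height % 2 == 0);
    const std::size_t ySize = static_cast<std::size_t>(width) * height;
    const std::size_t uvSize = ySize / 4;

    std::vector<char> frame;
    frame.reserve(ySize + 2 * uvSize);  // One allocation for the whole frame
    frame.insert(frame.end(), yBuffer, yBuffer + ySize);
    frame.insert(frame.end(), uBuffer, uBuffer + uvSize);
    frame.insert(frame.end(), vBuffer, vBuffer + uvSize);
    return frame;
}
```

To avoid the copy, allocate one buffer up front and point the Y, U, and V pointers at offsets `0`, `ySize`, and `ySize + uvSize`.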

---

## Common Issues

### Video Not Showing

**Cause**: `startVideo()` was not called after `setExternalVideoSource()`, so `onStartSend()` never fires

**Fix**:
```cpp
videoHelper->setExternalVideoSource(source);
videoHelper->startVideo();  // Required!
```

### Frame Rate Too Low

**Cause**: Producing one frame takes longer than the frame interval (about 33 ms at 30 fps)

**Fix**: Speed up frame generation or reduce the resolution
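
To confirm the cause, time the generator and compare it with the per-frame budget of `1000 / fps` milliseconds. A minimal sketch; both helpers are hypothetical and use only the standard library.

```cpp
#include <cassert>
#include <chrono>

// Hypothetical helper: average milliseconds per call of generate(frameNum)
template <typename Generator>
double AverageFrameMs(Generator generate, int samples) {
    assert(samples > 0);
    const auto start = std::chrono::steady_clock::now();
    for (int i = 0; i < samples; i++) {
        generate(i);
    }
    const std::chrono::duration<double, std::milli> total =
        std::chrono::steady_clock::now() - start;
    return total.count() / samples;
}

// Hypothetical helper: true if the average time fits within one frame interval
bool FitsFrameBudget(double averageMs, int fps) {
    assert(fps > 0);
    return averageMs < 1000.0 / fps;
}
```

Leave some headroom, because the `sendVideoFrame()` call shares the same interval.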

### Color Looks Wrong

**Cause**: RGB/BGR byte order mismatch, swapped U and V planes, or wrong YUV conversion coefficients

**Fix**: Confirm the input byte order, the plane order (Y, U, V), and the conversion formula
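
One way to narrow this down is to convert a solid red image and inspect the first byte of each plane. A minimal sketch, assuming the BT.601 coefficients used in `RGBToYUV420`, which map pure red to (82, 90, 240) and pure blue to (41, 240, 110); `DiagnoseRedFrame` is a hypothetical helper.

```cpp
#include <cassert>
#include <string>

// Hypothetical helper: pass the Y, U, V values produced for a solid red input.
// Cast plane bytes to unsigned char first so values above 127 stay positive.
std::string DiagnoseRedFrame(int y, int u, int v) {
    assert(y >= 0 && u >= 0 && v >= 0);
    if (y == 82 && u == 90 && v == 240) return "ok";
    if (y == 41 && u == 240 && v == 110) return "R and B swapped";  // Converted as blue
    if (y == 82 && u == 240 && v == 90) return "U and V swapped";
    return "different coefficients or range";
}
```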

---

## Related Documentation

- [Raw Video Capture](raw-video-capture.md) - Capture video
- [Send Raw Audio](send-raw-audio.md) - Audio injection
- [Canvas vs Raw Data](../concepts/canvas-vs-raw-data.md) - Rendering approaches
- [API Reference](../references/windows-reference.md) - Method signatures
