# Session Join Pattern

End-to-end example that initializes the SDK, registers a delegate, joins a session, and runs the message loop that delivers callbacks.

## Overview

```
┌─────────────┐    ┌─────────────┐    ┌─────────────┐    ┌───────────────┐
│   InitSDK   │───►│ AddListener │───►│ JoinSession │───►│ onSessionJoin │
│             │    │ (delegate)  │    │    (JWT)    │    │   callback    │
└─────────────┘    └─────────────┘    └─────────────┘    └───────────────┘
```
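
The last arrow in the diagram is easy to misread: `joinSession` only initiates the join, and `onSessionJoin` arrives later through the message loop. The minimal sketch below models that ordering in portable C++. `FakeSdk`, `pumpMessages`, `JoinTrace`, and `RunJoinSequence` are hypothetical names, and the internal queue is an assumption made for illustration, not a description of how the SDK is built.

```cpp
#include <cassert>
#include <functional>
#include <queue>
#include <utility>

// Hypothetical stand-in for the SDK object; not a real Zoom type.
class FakeSdk {
public:
    void addListener(std::function<void()> onSessionJoin) {
        listener_ = std::move(onSessionJoin);
    }

    // Assumption: joining only queues the callback, it does not invoke it.
    bool joinSession() {
        assert(listener_ && "register the listener before joining");
        pending_.push(listener_);
        return true;
    }

    // Plays the role of the PeekMessage/DispatchMessage loop.
    void pumpMessages() {
        while (!pending_.empty()) {
            std::function<void()> event = std::move(pending_.front());
            pending_.pop();
            event();
        }
    }

private:
    std::function<void()> listener_;
    std::queue<std::function<void()>> pending_;
};

struct JoinTrace {
    bool joinedBeforePump;
    bool joinedAfterPump;
};

// Records whether the callback has run before and after pumping.
JoinTrace RunJoinSequence() {
    bool inSession = false;
    FakeSdk sdk;
    sdk.addListener([&inSession] { inSession = true; });
    sdk.joinSession();

    JoinTrace trace{};
    trace.joinedBeforePump = inSession;  // false: callback is still queued
    sdk.pumpMessages();
    trace.joinedAfterPump = inSession;   // true: callback has been dispatched
    return trace;
}
```

Under this model, treat a successful `joinSession` return as "join requested" and put in-session work in `onSessionJoin`.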

---

## Complete Working Code

### main.cpp

```cpp
#include <windows.h>
#include <objbase.h>  // CoInitialize / CoUninitialize
#include <cstdint>
#include <iostream>
#include <fstream>
#include <string>
#include <thread>
#include <chrono>

// SDK headers
#include "zoom_video_sdk_api.h"
#include "zoom_video_sdk_interface.h"
#include "zoom_video_sdk_delegate_interface.h"

// JSON parsing (optional - for config file)
#include <json/json.h>

USING_ZOOM_VIDEO_SDK_NAMESPACE

// Global state
IZoomVideoSDK* g_sdk = nullptr;
bool g_inSession = false;
bool g_exit = false;

// Configuration
std::wstring g_jwt;
std::wstring g_sessionName;
std::wstring g_sessionPassword;
std::wstring g_userName;

//─────────────────────────────────────────────────────────────────────────────
// DELEGATE IMPLEMENTATION
//─────────────────────────────────────────────────────────────────────────────

class MyDelegate : public IZoomVideoSDKDelegate {
public:
    // === SESSION LIFECYCLE ===
    
    void onSessionJoin() override {
        std::cout << "[EVENT] Session joined successfully!" << std::endl;
        g_inSession = true;
        
        // Connect audio
        IZoomVideoSDKAudioHelper* audioHelper = g_sdk->getAudioHelper();
        if (audioHelper) {
            audioHelper->startAudio();
            std::cout << "[ACTION] Audio connected" << std::endl;
        }
        
        // Start video
        IZoomVideoSDKVideoHelper* videoHelper = g_sdk->getVideoHelper();
        if (videoHelper) {
            videoHelper->startVideo();
            std::cout << "[ACTION] Video started" << std::endl;
        }
    }
    
    void onSessionLeave() override {
        std::cout << "[EVENT] Session left" << std::endl;
        g_inSession = false;
        g_exit = true;
    }
    
    void onError(ZoomVideoSDKErrors errorCode, int detailErrorCode) override {
        std::cout << "[ERROR] Code: " << errorCode 
                  << ", Detail: " << detailErrorCode << std::endl;
    }
    
    // === USER EVENTS ===
    
    void onUserJoin(IZoomVideoSDKUserHelper* helper,
                    IVideoSDKVector<IZoomVideoSDKUser*>* userList) override {
        for (int i = 0; i < userList->GetCount(); i++) {
            IZoomVideoSDKUser* user = userList->GetItem(i);
            std::wcout << L"[EVENT] User joined: " << user->getUserName() << std::endl;
        }
    }
    
    void onUserLeave(IZoomVideoSDKUserHelper* helper,
                     IVideoSDKVector<IZoomVideoSDKUser*>* userList) override {
        for (int i = 0; i < userList->GetCount(); i++) {
            IZoomVideoSDKUser* user = userList->GetItem(i);
            std::wcout << L"[EVENT] User left: " << user->getUserName() << std::endl;
        }
    }
    
    void onUserVideoStatusChanged(IZoomVideoSDKVideoHelper* helper,
                                  IVideoSDKVector<IZoomVideoSDKUser*>* userList) override {
        for (int i = 0; i < userList->GetCount(); i++) {
            IZoomVideoSDKUser* user = userList->GetItem(i);
            bool isOn = user->GetVideoPipe()->getVideoStatus().isOn;
            std::wcout << L"[EVENT] Video " << (isOn ? L"ON" : L"OFF") 
                       << L": " << user->getUserName() << std::endl;
        }
    }
    
    void onUserAudioStatusChanged(IZoomVideoSDKAudioHelper* helper,
                                  IVideoSDKVector<IZoomVideoSDKUser*>* userList) override {
        for (int i = 0; i < userList->GetCount(); i++) {
            IZoomVideoSDKUser* user = userList->GetItem(i);
            bool isMuted = user->getAudioStatus().isMuted;
            std::wcout << L"[EVENT] Audio " << (isMuted ? L"muted" : L"unmuted") 
                       << L": " << user->getUserName() << std::endl;
        }
    }
    
    // === CHAT ===
    
    void onChatNewMessageNotify(IZoomVideoSDKChatHelper* helper,
                                IZoomVideoSDKChatMessage* msg) override {
        std::wcout << L"[CHAT] " << msg->getSendUser()->getUserName() 
                   << L": " << msg->getContent() << std::endl;
    }
    
    // === REQUIRED EMPTY IMPLEMENTATIONS ===
    // All pure virtual methods must be implemented. Check this list against
    // zoom_video_sdk_delegate_interface.h and add any that are missing.
    
    void onSessionLeave(ZoomVideoSDKSessionLeaveReason reason) override {}
    void onSessionNeedPassword(IZoomVideoSDKPasswordHandler* handler) override {}
    void onSessionPasswordWrong(IZoomVideoSDKPasswordHandler* handler) override {}
    void onUserHostChanged(IZoomVideoSDKUserHelper* helper, IZoomVideoSDKUser* user) override {}
    void onUserManagerChanged(IZoomVideoSDKUser* user) override {}
    void onUserNameChanged(IZoomVideoSDKUser* user) override {}
    void onUserActiveAudioChanged(IZoomVideoSDKAudioHelper* helper, IVideoSDKVector<IZoomVideoSDKUser*>* list) override {}
    void onMixedAudioRawDataReceived(AudioRawData* data) override {}
    void onOneWayAudioRawDataReceived(AudioRawData* data, IZoomVideoSDKUser* user) override {}
    void onSharedAudioRawDataReceived(AudioRawData* data) override {}
    void onUserShareStatusChanged(IZoomVideoSDKShareHelper* helper, IZoomVideoSDKUser* user, IZoomVideoSDKShareAction* action) override {}
    void onShareContentChanged(IZoomVideoSDKShareHelper* helper, IZoomVideoSDKUser* user, IZoomVideoSDKShareAction* action) override {}
    void onFailedToStartShare(IZoomVideoSDKShareHelper* helper, IZoomVideoSDKUser* user) override {}
    void onShareContentSizeChanged(IZoomVideoSDKShareHelper* helper, IZoomVideoSDKUser* user, IZoomVideoSDKShareAction* action) override {}
    void onLiveStreamStatusChanged(IZoomVideoSDKLiveStreamHelper* helper, ZoomVideoSDKLiveStreamStatus status) override {}
    void onChatMsgDeleteNotification(IZoomVideoSDKChatHelper* helper, const zchar_t* msgID, ZoomVideoSDKChatMessageDeleteType type) override {}
    void onChatPrivilegeChanged(IZoomVideoSDKChatHelper* helper, ZoomVideoSDKChatPrivilegeType privilege) override {}
    void onLiveTranscriptionStatus(ZoomVideoSDKLiveTranscriptionStatus status) override {}
    void onLiveTranscriptionMsgInfoReceived(ILiveTranscriptionMessageInfo* info) override {}
    void onOriginalLanguageMsgReceived(ILiveTranscriptionMessageInfo* info) override {}
    void onLiveTranscriptionMsgError(ILiveTranscriptionLanguage* spoken, ILiveTranscriptionLanguage* transcript) override {}
    void onProxyDetectComplete() override {}
    void onProxySettingNotification(IZoomVideoSDKProxySettingHandler* handler) override {}
    void onSSLCertVerifiedFailNotification(IZoomVideoSDKSSLCertificateInfo* info) override {}
    void onUserVideoNetworkStatusChanged(ZoomVideoSDKNetworkStatus status, IZoomVideoSDKUser* user) override {}
    void onCallCRCDeviceStatusChanged(ZoomVideoSDKCRCCallStatus status) override {}
    void onVideoCanvasSubscribeFail(ZoomVideoSDKSubscribeFailReason reason, IZoomVideoSDKUser* user, void* handle) override {}
    void onShareCanvasSubscribeFail(IZoomVideoSDKUser* user, void* handle, IZoomVideoSDKShareAction* action) override {}
    void onAnnotationHelperCleanUp(IZoomVideoSDKAnnotationHelper* helper) override {}
    void onAnnotationPrivilegeChange(IZoomVideoSDKUser* user, IZoomVideoSDKShareAction* action) override {}
    void onAnnotationHelperActived(void* handle) override {}
    void onSendFileStatus(IZoomVideoSDKSendFile* file, const FileTransferStatus& status) override {}
    void onReceiveFileStatus(IZoomVideoSDKReceiveFile* file, const FileTransferStatus& status) override {}
    void onInviteByPhoneStatus(PhoneStatus status, PhoneFailedReason reason) override {}
    void onCalloutJoinSuccess(IZoomVideoSDKUser* user, const zchar_t* phoneNumber) override {}
    void onCameraControlRequestResult(IZoomVideoSDKUser* user, bool approved) override {}
    void onCameraControlRequestReceived(IZoomVideoSDKUser* user, ZoomVideoSDKCameraControlRequestType type, IZoomVideoSDKCameraControlRequestHandler* handler) override {}
    void onCommandReceived(IZoomVideoSDKUser* sender, const zchar_t* cmd) override {}
    void onCommandChannelConnectResult(bool success) override {}
    void onCloudRecordingStatus(RecordingStatus status, IZoomVideoSDKRecordingConsentHandler* handler) override {}
    void onHostAskUnmute() override {}
    void onUserRecordingConsent(IZoomVideoSDKUser* user) override {}
    void onMultiCameraStreamStatusChanged(ZoomVideoSDKMultiCameraStreamStatus status, IZoomVideoSDKUser* user, IZoomVideoSDKRawDataPipe* pipe) override {}
    void onMicSpeakerVolumeChanged(unsigned int micVol, unsigned int speakerVol) override {}
    void onAudioDeviceStatusChanged(ZoomVideoSDKAudioDeviceType type, ZoomVideoSDKAudioDeviceStatus status) override {}
    void onTestMicStatusChanged(ZoomVideoSDK_TESTMIC_STATUS status) override {}
    void onSelectedAudioDeviceChanged() override {}
    void onCameraListChanged() override {}
    void onSpotlightVideoChanged(IZoomVideoSDKVideoHelper* helper, IVideoSDKVector<IZoomVideoSDKUser*>* list) override {}
    void onVideoAlphaChannelStatusChanged(bool isOn) override {}
    void onRemoteControlStatus(IZoomVideoSDKUser* user, IZoomVideoSDKShareAction* action, ZoomVideoSDKRemoteControlStatus status) override {}
    void onRemoteControlRequestReceived(IZoomVideoSDKUser* user, IZoomVideoSDKShareAction* action, IZoomVideoSDKRemoteControlRequestHandler* handler) override {}
    void onRemoteControlServiceInstallResult(bool success) override {}
    void onBindIncomingLiveStreamResponse(bool success, const zchar_t* streamKeyID) override {}
    void onUnbindIncomingLiveStreamResponse(bool success, const zchar_t* streamKeyID) override {}
    void onIncomingLiveStreamStatusResponse(bool success, IVideoSDKVector<IncomingLiveStreamStatus>* list) override {}
    void onStartIncomingLiveStreamResponse(bool success, const zchar_t* streamKeyID) override {}
    void onStopIncomingLiveStreamResponse(bool success, const zchar_t* streamKeyID) override {}
    void onUserWhiteboardShareStatusChanged(IZoomVideoSDKUser* user, IZoomVideoSDKWhiteboardHelper* helper) override {}
};

//─────────────────────────────────────────────────────────────────────────────
// CONFIGURATION
//─────────────────────────────────────────────────────────────────────────────

bool LoadConfig(const std::string& filename) {
    std::ifstream file(filename);
    if (!file.is_open()) {
        std::cerr << "Cannot open " << filename << std::endl;
        return false;
    }
    
    Json::Value config;
    file >> config;
    
    std::string jwt = config["jwt"].asString();
    std::string sessionName = config["session_name"].asString();
    std::string password = config.get("password", "").asString();
    std::string userName = config.get("user_name", "Bot").asString();
    
    g_jwt = std::wstring(jwt.begin(), jwt.end());
    g_sessionName = std::wstring(sessionName.begin(), sessionName.end());
    g_sessionPassword = std::wstring(password.begin(), password.end());
    g_userName = std::wstring(userName.begin(), userName.end());
    
    return true;
}

//─────────────────────────────────────────────────────────────────────────────
// SDK OPERATIONS
//─────────────────────────────────────────────────────────────────────────────

bool InitializeSDK() {
    g_sdk = CreateZoomVideoSDKObj();
    if (!g_sdk) {
        std::cerr << "Failed to create SDK object" << std::endl;
        return false;
    }
    
    ZoomVideoSDKInitParams params;
    params.domain = L"https://zoom.us";
    params.enableLog = true;
    params.logFilePrefix = L"zoom_video_sdk";
    params.videoRawDataMemoryMode = ZoomVideoSDKRawDataMemoryModeHeap;
    params.shareRawDataMemoryMode = ZoomVideoSDKRawDataMemoryModeHeap;
    params.audioRawDataMemoryMode = ZoomVideoSDKRawDataMemoryModeHeap;
    
    ZoomVideoSDKErrors err = g_sdk->initialize(params);
    if (err != ZoomVideoSDKErrors_Success) {
        std::cerr << "SDK initialize failed: " << err << std::endl;
        DestroyZoomVideoSDKObj();  // Release the object created above
        g_sdk = nullptr;
        return false;
    }
    
    std::cout << "SDK initialized successfully" << std::endl;
    return true;
}

bool JoinSession() {
    // Register delegate BEFORE joining
    g_sdk->addListener(new MyDelegate());
    
    ZoomVideoSDKSessionContext context;
    context.sessionName = g_sessionName.c_str();
    context.userName = g_userName.c_str();
    context.token = g_jwt.c_str();
    context.sessionPassword = g_sessionPassword.c_str();
    
    // IMPORTANT: Join with audio and video off; start them in onSessionJoin
    context.audioOption.connect = false;
    context.audioOption.mute = true;
    context.videoOption.localVideoOn = false;
    
    IZoomVideoSDKSession* session = g_sdk->joinSession(context);
    if (!session) {
        std::cerr << "joinSession returned null" << std::endl;
        return false;
    }
    
    std::cout << "Join session initiated..." << std::endl;
    return true;
}

void Cleanup() {
    if (g_sdk) {
        if (g_inSession) {
            g_sdk->leaveSession(false);  // false: leave without ending the session
        }
        g_sdk->cleanup();
        DestroyZoomVideoSDKObj();
        g_sdk = nullptr;
    }
}

//─────────────────────────────────────────────────────────────────────────────
// MAIN
//─────────────────────────────────────────────────────────────────────────────

int main() {
    // Initialize COM (required for some SDK features)
    CoInitialize(NULL);
    
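    // Load configuration
    if (!LoadConfig("config.json")) {
        CoUninitialize();
        return 1;
    }
    
    // Initialize SDK
    if (!InitializeSDK()) {
        CoUninitialize();
        return 1;
    }
    
    // Join session
    if (!JoinSession()) {
        Cleanup();
        CoUninitialize();
        return 1;
    }
    
    // Ctrl+C kills the process by default, which would skip Cleanup().
    // The handler runs on another thread, so post WM_QUIT to the main thread.
    static const DWORD mainThreadId = GetCurrentThreadId();
    SetConsoleCtrlHandler([](DWORD type) -> BOOL {
        if (type != CTRL_C_EVENT) return FALSE;
        PostThreadMessage(mainThreadId, WM_QUIT, 0, 0);
        return TRUE;
    }, TRUE);
    
    // ═══════════════════════════════════════════════════════════════════════
    // CRITICAL: Windows message loop
    // Without this, callbacks will NEVER fire!
    // ═══════════════════════════════════════════════════════════════════════
    std::cout << "Running message loop (Ctrl+C to exit)..." << std::endl;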
    
    MSG msg;
    while (!g_exit) {
        // Process all pending Windows messages
        while (PeekMessage(&msg, NULL, 0, 0, PM_REMOVE)) {
            if (msg.message == WM_QUIT) {
                g_exit = true;
                break;
            }
            TranslateMessage(&msg);
            DispatchMessage(&msg);
        }
        
        // Small sleep to avoid busy-waiting
        std::this_thread::sleep_for(std::chrono::milliseconds(10));
    }
    
    // Cleanup
    Cleanup();
    CoUninitialize();
    
    std::cout << "Exited cleanly" << std::endl;
    return 0;
}
```

### config.json

```json
{
  "jwt": "eyJhbGciOiJIUzI1NiIsInR5cCI6IkpXVCJ9...",
  "session_name": "my-session",
  "password": "",
  "user_name": "Bot"
}
```
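
The `jwt` value above is a truncated placeholder. A signed JWT in compact form is three base64url segments separated by dots, so a quick shape check can catch an unreplaced placeholder before the join is attempted. This is a minimal sketch: `LooksLikeJwt` is a hypothetical helper, and it does not verify the signature, claims, or expiry.

```cpp
#include <cctype>
#include <cstddef>
#include <string>

// Hypothetical helper: true if the token is three non-empty,
// dot-separated base64url segments. Shape check only.
bool LooksLikeJwt(const std::string& token) {
    int segments = 1;
    std::size_t segmentLength = 0;
    for (unsigned char c : token) {
        if (c == '.') {
            if (segmentLength == 0) return false;  // Empty segment, e.g. "..."
            ++segments;
            segmentLength = 0;
        } else if (std::isalnum(c) || c == '-' || c == '_') {
            ++segmentLength;
        } else {
            return false;  // Outside the base64url alphabet
        }
    }
    return segments == 3 && segmentLength > 0;
}
```

One place to call it is `LoadConfig`, right after `jwt` is read, returning `false` when the check fails.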

---

## Key Points

### 1. Register Delegate BEFORE Joining

```cpp
// CORRECT
g_sdk->addListener(new MyDelegate());
g_sdk->joinSession(context);

// WRONG - callbacks will be missed
g_sdk->joinSession(context);
g_sdk->addListener(new MyDelegate());  // Too late!
```
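
One way to keep the order from regressing is to put both calls behind a single function. In this sketch, `RegisterThenJoin` and `RecordingSdk` are hypothetical; the only assumptions about the SDK are the ones the sample already makes, that `addListener` takes a delegate pointer and `joinSession` returns null on failure.

```cpp
#include <string>
#include <vector>

// Hypothetical helper: always registers the listener before joining.
template <typename Sdk, typename Listener, typename Context>
bool RegisterThenJoin(Sdk& sdk, Listener* listener, Context& context) {
    if (listener == nullptr) return false;  // Refuse to join with no delegate
    sdk.addListener(listener);
    return sdk.joinSession(context) != nullptr;
}

// Hypothetical test double that records call order; not a real Zoom type.
struct RecordingSdk {
    std::vector<std::string> calls;
    int session = 0;

    void addListener(int*) { calls.push_back("addListener"); }

    int* joinSession(int&) {
        calls.push_back("joinSession");
        return &session;
    }
};
```

With the real objects the call would look like `RegisterThenJoin(*g_sdk, listener, context)`, where `listener` is a `MyDelegate*` that outlives the session.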

### 2. Set audioOption.connect = false

```cpp
context.audioOption.connect = false;  // Connect in onSessionJoin
context.audioOption.mute = true;
```

Then connect audio in the callback:

```cpp
void onSessionJoin() override {
    g_sdk->getAudioHelper()->startAudio();
}
```

### 3. Windows Message Loop is MANDATORY

```cpp
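// NOT optional: SDK callbacks fire only while this loop dispatches messages
while (!g_exit) {
    MSG msg;
    while (PeekMessage(&msg, NULL, 0, 0, PM_REMOVE)) {
        if (msg.message == WM_QUIT) {
            g_exit = true;
            break;
        }
        TranslateMessage(&msg);
        DispatchMessage(&msg);
    }
    Sleep(10);  // Avoid busy-waiting
}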
```
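
The same rule applies whenever the main thread waits for a callback: it has to keep pumping while it waits, or the callback cannot be delivered. A minimal sketch of a bounded wait follows. `PumpUntil`, `pump`, and `done` are hypothetical names, and the pump is passed in so the helper needs no Windows headers.

```cpp
#include <chrono>
#include <functional>
#include <thread>

// Hypothetical helper: calls pump() until done() is true or the timeout expires.
// Returns true if done() became true, false on timeout.
bool PumpUntil(const std::function<void()>& pump,
               const std::function<bool()>& done,
               std::chrono::milliseconds timeout) {
    const auto deadline = std::chrono::steady_clock::now() + timeout;
    while (!done()) {
        if (std::chrono::steady_clock::now() >= deadline) return false;
        pump();  // Assumption: drains pending messages and returns promptly
        std::this_thread::sleep_for(std::chrono::milliseconds(10));
    }
    return true;
}
```

Passing the inner `PeekMessage` loop as `pump` and `[] { return g_inSession; }` as `done` gives a join timeout. Using `[] { return !g_inSession; }` after `leaveSession` gives `onSessionLeave` a chance to fire before `cleanup`.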

### 4. Implement ALL Delegate Methods

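The `IZoomVideoSDKDelegate` interface has 80+ pure virtual methods. **All must be implemented**, even if empty; if one is missing, the delegate class stays abstract and instantiating it is a compile error. The sample above overrides fewer than 80, so compare it with `zoom_video_sdk_delegate_interface.h` and add any that are missing.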
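
One option for keeping the empty overrides out of application code is to collect them in a base class. The sketch below uses `IDelegate`, a hypothetical three-method stand-in for `IZoomVideoSDKDelegate`, with `int` in place of `ZoomVideoSDKSessionLeaveReason`. `EmptyDelegate` and `SessionDelegate` are also hypothetical.

```cpp
#include <type_traits>

// Hypothetical stand-in for IZoomVideoSDKDelegate.
struct IDelegate {
    virtual ~IDelegate() = default;
    virtual void onSessionJoin() = 0;
    virtual void onSessionLeave() = 0;
    virtual void onSessionLeave(int reason) = 0;
};

// Holds every empty override in one place.
struct EmptyDelegate : IDelegate {
    void onSessionJoin() override {}
    void onSessionLeave() override {}
    void onSessionLeave(int) override {}
};

// Overrides only the callbacks the application uses.
struct SessionDelegate : EmptyDelegate {
    using EmptyDelegate::onSessionLeave;  // Keeps the (int) overload visible
    bool inSession = false;

    void onSessionJoin() override { inSession = true; }
    void onSessionLeave() override { inSession = false; }
};

// Fails to compile if any pure virtual method is still unimplemented.
static_assert(!std::is_abstract<EmptyDelegate>::value,
              "EmptyDelegate is missing an override");
```

If the interface gains a pure virtual method, only the base class needs a new stub, and the `static_assert` points at it.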

---

## Related Documentation

- [Windows Message Loop](../troubleshooting/windows-message-loop.md) - Why the message loop is critical
- [Delegate Methods](../references/delegate-methods.md) - All 80+ callback methods
- [Video Rendering](video-rendering.md) - Subscribe to video after joining
- [SDK Architecture Pattern](../concepts/sdk-architecture-pattern.md) - Universal pattern

---

**TL;DR**: Initialize → Add delegate → Join with `audioOption.connect = false` → Run message loop → Connect audio in `onSessionJoin`.
