# Live Transcription

Example code for real-time speech-to-text transcription with the Zoom Video SDK on Windows.

**Official Sample**: `VSDK_TranscriptionAndTranslation` in [videosdk-windows-rawdata-sample](https://github.com/zoom/videosdk-windows-rawdata-sample)

---

## Overview

Live transcription converts session speech into real-time captions. Features:
- Automatic speech recognition
- Multiple language support
- Speaker identification
- Translation (optional)

```
┌─────────────────────────────────────────────────────────────────┐
│                    TRANSCRIPTION FLOW                           │
├─────────────────────────────────────────────────────────────────┤
│  1. Enable transcription → startLiveTranscription()             │
│  2. Receive captions → onLiveTranscriptionMsgInfoReceived()     │
│  3. Display/process text                                        │
└─────────────────────────────────────────────────────────────────┘
```

---

## Prerequisites

- Live transcription enabled for the session
- A valid Zoom account that includes the transcription feature

---

## Complete Working Code

### TranscriptionManager.h

```cpp
#pragma once
#include <windows.h>
#include <string>
#include <vector>
#include <functional>
#include "zoom_video_sdk_interface.h"

USING_ZOOM_VIDEO_SDK_NAMESPACE

struct TranscriptionMessage {
    std::wstring speakerName;
    std::wstring text;
    bool isFinal;
    unsigned long long timestamp;
};

class TranscriptionManager {
public:
    TranscriptionManager(IZoomVideoSDK* sdk);
    
    // Control
    bool StartTranscription();
    bool StopTranscription();
    bool IsTranscribing() const { return m_isTranscribing; }
    
    // Language settings
    bool SetSpokenLanguage(ILiveTranscriptionLanguage* language);
    bool SetTranslationLanguage(ILiveTranscriptionLanguage* language);
    // Returns the available spoken languages (not translation targets)
    std::vector<ILiveTranscriptionLanguage*> GetAvailableLanguages();
    
    // Callbacks from delegate
    void OnStatusChanged(ZoomVideoSDKLiveTranscriptionStatus status);
    void OnMessageReceived(ILiveTranscriptionMessageInfo* info);
    void OnOriginalLanguageReceived(ILiveTranscriptionMessageInfo* info);
    void OnError(ILiveTranscriptionLanguage* spoken, 
                 ILiveTranscriptionLanguage* transcript);
    
    // Set message handler
    using MessageCallback = std::function<void(const TranscriptionMessage&)>;
    void SetMessageHandler(MessageCallback callback) { m_callback = callback; }
    
private:
    IZoomVideoSDK* m_sdk;
    IZoomVideoSDKLiveTranscriptionHelper* m_helper;
    bool m_isTranscribing;
    MessageCallback m_callback;
};
```

### TranscriptionManager.cpp

```cpp
#include "TranscriptionManager.h"
#include <iostream>

TranscriptionManager::TranscriptionManager(IZoomVideoSDK* sdk)
    : m_sdk(sdk)
    , m_helper(nullptr)
    , m_isTranscribing(false) {
}

bool TranscriptionManager::StartTranscription() {
    m_helper = m_sdk->getLiveTranscriptionHelper();
    if (!m_helper) {
        std::cout << "Transcription helper not available" << std::endl;
        return false;
    }
    
    // Check if transcription is available
    if (!m_helper->canStartLiveTranscription()) {
        std::cout << "Cannot start transcription" << std::endl;
        return false;
    }
    
    ZoomVideoSDKErrors err = m_helper->startLiveTranscription();
    if (err == ZoomVideoSDKErrors_Success) {
        std::cout << "Transcription started" << std::endl;
        return true;
    }
    
    std::cout << "Start transcription failed: " << err << std::endl;
    return false;
}

bool TranscriptionManager::StopTranscription() {
    if (!m_helper) return false;
    
    ZoomVideoSDKErrors err = m_helper->stopLiveTranscription();
    if (err == ZoomVideoSDKErrors_Success) {
        std::cout << "Transcription stopped" << std::endl;
        m_isTranscribing = false;
        return true;
    }
    
    std::cout << "Stop transcription failed: " << err << std::endl;
    return false;
}

std::vector<ILiveTranscriptionLanguage*> TranscriptionManager::GetAvailableLanguages() {
    std::vector<ILiveTranscriptionLanguage*> languages;
    
    if (!m_helper) {
        m_helper = m_sdk->getLiveTranscriptionHelper();
    }
    
    if (m_helper) {
        IVideoSDKVector<ILiveTranscriptionLanguage*>* langList = 
            m_helper->getAvailableSpokenLanguages();
        
        if (langList) {
            for (int i = 0; i < langList->GetCount(); i++) {
                languages.push_back(langList->GetItem(i));
            }
        }
    }
    
    return languages;
}

bool TranscriptionManager::SetSpokenLanguage(ILiveTranscriptionLanguage* language) {
    if (!m_helper || !language) return false;
    
    ZoomVideoSDKErrors err = m_helper->setSpokenLanguage(language);
    if (err == ZoomVideoSDKErrors_Success) {
        std::wcout << L"Spoken language set to: " 
                   << language->getLTTLanguageName() << std::endl;
        return true;
    }
    return false;
}

bool TranscriptionManager::SetTranslationLanguage(ILiveTranscriptionLanguage* language) {
    if (!m_helper || !language) return false;
    
    ZoomVideoSDKErrors err = m_helper->setTranslationLanguage(language);
    if (err == ZoomVideoSDKErrors_Success) {
        std::wcout << L"Translation language set to: " 
                   << language->getLTTLanguageName() << std::endl;
        return true;
    }
    return false;
}

void TranscriptionManager::OnStatusChanged(ZoomVideoSDKLiveTranscriptionStatus status) {
    switch (status) {
        case ZoomVideoSDKLiveTranscription_Status_Start:
            std::cout << "Transcription started" << std::endl;
            m_isTranscribing = true;
            break;
            
        case ZoomVideoSDKLiveTranscription_Status_Stop:
            std::cout << "Transcription stopped" << std::endl;
            m_isTranscribing = false;
            break;
            
        case ZoomVideoSDKLiveTranscription_Status_Connecting:
            std::cout << "Transcription connecting..." << std::endl;
            break;
            
        default:
            std::cout << "Transcription status: " << status << std::endl;
    }
}

void TranscriptionManager::OnMessageReceived(ILiveTranscriptionMessageInfo* info) {
    if (!info) return;
    
    TranscriptionMessage msg;
    
    // Get speaker
    IZoomVideoSDKUser* speaker = info->getSpeaker();
    if (speaker) {
        msg.speakerName = speaker->getUserName();
    }
    
    // Get text
    const zchar_t* text = info->getMessageContent();
    if (text) {
        msg.text = text;
    }
    
    // Get metadata
    msg.isFinal = (info->getMessageType() == 
                   ZoomVideoSDKLiveTranscriptionOperationType_Complete);
    msg.timestamp = info->getTimeStamp();
    
    // Display
    std::wcout << L"[" << msg.speakerName << L"] " << msg.text;
    if (msg.isFinal) {
        std::wcout << L" (final)";
    }
    std::wcout << std::endl;
    
    // Call user handler
    if (m_callback) {
        m_callback(msg);
    }
}

void TranscriptionManager::OnOriginalLanguageReceived(ILiveTranscriptionMessageInfo* info) {
    // Original language message (before translation)
    if (!info) return;
    
    const zchar_t* text = info->getMessageContent();
    if (text) {
        std::wcout << L"[Original] " << text << std::endl;
    }
}

void TranscriptionManager::OnError(ILiveTranscriptionLanguage* spoken,
                                    ILiveTranscriptionLanguage* transcript) {
    std::cout << "Transcription error" << std::endl;
    if (spoken) {
        std::wcout << L"Spoken language: " << spoken->getLTTLanguageName() << std::endl;
    }
    if (transcript) {
        std::wcout << L"Transcript language: " << transcript->getLTTLanguageName() << std::endl;
    }
}
```

### Using in Delegate

```cpp
class MyDelegate : public IZoomVideoSDKDelegate {
private:
    TranscriptionManager* m_transcription;
    
public:
    MyDelegate(IZoomVideoSDK* sdk) {
        m_transcription = new TranscriptionManager(sdk);
        
        // Set message handler
        m_transcription->SetMessageHandler([](const TranscriptionMessage& msg) {
            // Process transcription (e.g., save to file, analyze)
            if (msg.isFinal) {
                SaveTranscript(msg.speakerName, msg.text);
            }
        });
    }
    
    void onSessionJoin() override {
        // Start transcription
        m_transcription->StartTranscription();
    }
    
    void onLiveTranscriptionStatus(ZoomVideoSDKLiveTranscriptionStatus status) override {
        m_transcription->OnStatusChanged(status);
    }
    
    void onLiveTranscriptionMsgInfoReceived(ILiveTranscriptionMessageInfo* info) override {
        m_transcription->OnMessageReceived(info);
    }
    
    void onOriginalLanguageMsgReceived(ILiveTranscriptionMessageInfo* info) override {
        m_transcription->OnOriginalLanguageReceived(info);
    }
    
    void onLiveTranscriptionMsgError(ILiveTranscriptionLanguage* spoken,
                                      ILiveTranscriptionLanguage* transcript) override {
        m_transcription->OnError(spoken, transcript);
    }
    
    // ... other callbacks
};
```
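The message handler calls `SaveTranscript`, which the application has to supply. One possible version is sketched here: it converts the wide strings to UTF-8 and appends one line per final caption. The helpers `ToUtf8` and `FormatTranscriptLine`, the line format, and the file name `transcript.txt` are hypothetical choices, not SDK features.

```cpp
#include <cstddef>
#include <cstdint>
#include <fstream>
#include <mutex>
#include <string>

// Hypothetical helper: encodes a wide string as UTF-8.
// wchar_t is UTF-16 on Windows, so surrogate pairs are merged first.
std::string ToUtf8(const std::wstring& in) {
    std::string out;
    for (std::size_t i = 0; i < in.size(); ++i) {
        std::uint32_t cp = static_cast<std::uint32_t>(in[i]);
        if (cp >= 0xD800 && cp <= 0xDBFF && i + 1 < in.size()) {
            std::uint32_t low = static_cast<std::uint32_t>(in[i + 1]);
            if (low >= 0xDC00 && low <= 0xDFFF) {
                cp = 0x10000 + ((cp - 0xD800) << 10) + (low - 0xDC00);
                ++i;
            }
        }
        // Replace unpaired surrogates with U+FFFD
        if (cp >= 0xD800 && cp <= 0xDFFF) cp = 0xFFFD;

        if (cp < 0x80) {
            out += static_cast<char>(cp);
        } else if (cp < 0x800) {
            out += static_cast<char>(0xC0 | (cp >> 6));
            out += static_cast<char>(0x80 | (cp & 0x3F));
        } else if (cp < 0x10000) {
            out += static_cast<char>(0xE0 | (cp >> 12));
            out += static_cast<char>(0x80 | ((cp >> 6) & 0x3F));
            out += static_cast<char>(0x80 | (cp & 0x3F));
        } else {
            out += static_cast<char>(0xF0 | (cp >> 18));
            out += static_cast<char>(0x80 | ((cp >> 12) & 0x3F));
            out += static_cast<char>(0x80 | ((cp >> 6) & 0x3F));
            out += static_cast<char>(0x80 | (cp & 0x3F));
        }
    }
    return out;
}

// Hypothetical line format: "[speaker] text"
std::string FormatTranscriptLine(const std::wstring& speaker,
                                 const std::wstring& text) {
    return "[" + ToUtf8(speaker) + "] " + ToUtf8(text) + "\n";
}

void SaveTranscript(const std::wstring& speaker, const std::wstring& text) {
    // Serializes writes in case the function is called from several threads
    static std::mutex fileMutex;
    std::lock_guard<std::mutex> lock(fileMutex);

    // "transcript.txt" is a hypothetical output path
    std::ofstream file("transcript.txt", std::ios::app | std::ios::binary);
    file << FormatTranscriptLine(speaker, text);
}
```

Writing UTF-8 bytes through a narrow stream avoids depending on the locale of a wide stream, which matters for Chinese or Japanese captions.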

---

## Message Types

| Type | Description |
|------|-------------|
| `ZoomVideoSDKLiveTranscriptionOperationType_N` | Interim result (may change) |
| `ZoomVideoSDKLiveTranscriptionOperationType_Complete` | Final result |
| `ZoomVideoSDKLiveTranscriptionOperationType_Update` | Updated previous result |

**Note**: Interim results allow real-time display but may be revised, so persist only final results.

---

## ILiveTranscriptionMessageInfo Methods

| Method | Returns | Description |
|--------|---------|-------------|
| `getMessageContent()` | `const zchar_t*` | Transcribed text |
| `getSpeaker()` | `IZoomVideoSDKUser*` | Speaker user object |
| `getTimeStamp()` | `unsigned long long` | Message timestamp |
| `getMessageType()` | `ZoomVideoSDKLiveTranscriptionOperationType` | Interim, updated, or final result |
| `getMessageID()` | `const zchar_t*` | Unique message ID |
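Several of these methods return raw pointers, so a cautious pattern is to copy the values out during the callback and hand the copies to other code. `CaptionSnapshot`, `Snapshot`, and `CaptionQueue` are hypothetical names.

```cpp
#include <mutex>
#include <string>
#include <utility>
#include <vector>

// Hypothetical value type that owns its strings
struct CaptionSnapshot {
    std::wstring id;
    std::wstring speaker;
    std::wstring text;
    unsigned long long timestamp = 0;
};

inline std::wstring CopyOrEmpty(const wchar_t* s) {
    return s ? std::wstring(s) : std::wstring();
}

// Info is expected to expose the methods listed in the table.
template <typename Info>
CaptionSnapshot Snapshot(Info* info) {
    CaptionSnapshot snap;
    if (!info) return snap;
    snap.id = CopyOrEmpty(info->getMessageID());
    snap.text = CopyOrEmpty(info->getMessageContent());
    snap.timestamp = info->getTimeStamp();
    if (auto* speaker = info->getSpeaker()) {
        snap.speaker = CopyOrEmpty(speaker->getUserName());
    }
    return snap;
}

// Hypothetical hand-off between the callback and a consumer thread
class CaptionQueue {
public:
    void Push(CaptionSnapshot snap) {
        std::lock_guard<std::mutex> lock(m_mutex);
        m_pending.push_back(std::move(snap));
    }

    // Returns all pending captions and leaves the queue empty
    std::vector<CaptionSnapshot> Drain() {
        std::vector<CaptionSnapshot> out;
        std::lock_guard<std::mutex> lock(m_mutex);
        out.swap(m_pending);
        return out;
    }

private:
    std::mutex m_mutex;
    std::vector<CaptionSnapshot> m_pending;
};
```

A callback would call `queue.Push(Snapshot(info))` and return, leaving rendering or file I/O to whichever thread calls `Drain()`.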

---

## Language Support

### List Available Languages

```cpp
// Prints the ID and name of each available spoken language
auto languages = transcriptionManager->GetAvailableLanguages();
for (auto lang : languages) {
    std::wcout << lang->getLTTLanguageID() << L": " 
               << lang->getLTTLanguageName() << std::endl;
}
```

### Common Language Codes

| Code | Language |
|------|----------|
| `en` | English |
| `es` | Spanish |
| `fr` | French |
| `de` | German |
| `zh` | Chinese |
| `ja` | Japanese |
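If a user setting stores one of these codes, a small lookup can turn it into a display name. This is a minimal sketch with a hypothetical helper, `LanguageNameForCode`. Accepting region suffixes such as `en-US` is an application-side assumption, not SDK behavior.

```cpp
#include <cwctype>
#include <map>
#include <string>

// Hypothetical helper: returns an empty string for unknown codes
std::wstring LanguageNameForCode(const std::wstring& code) {
    static const std::map<std::wstring, std::wstring> kNames = {
        {L"en", L"English"}, {L"es", L"Spanish"}, {L"fr", L"French"},
        {L"de", L"German"},  {L"zh", L"Chinese"}, {L"ja", L"Japanese"},
    };

    // Assumption: input may carry a region suffix ("en-US" or "en_US")
    std::wstring base = code.substr(0, code.find_first_of(L"-_"));
    for (wchar_t& c : base) {
        c = static_cast<wchar_t>(std::towlower(c));
    }

    auto it = kNames.find(base);
    return it != kNames.end() ? it->second : std::wstring();
}
```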

---

## Common Issues

### Transcription Not Available

**Cause**: The feature is not enabled for the session

**Fix**: Check `canStartLiveTranscription()` before starting:
```cpp
if (helper->canStartLiveTranscription()) {
    helper->startLiveTranscription();
}
```

### No Messages Received

**Cause**: No one is speaking, or audio is not connected

**Fix**: Connect audio before starting transcription:
```cpp
void onSessionJoin() override {
    sdk->getAudioHelper()->startAudio();  // Connect audio first
    transcription->StartTranscription();
}
```
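Starting transcription can be deferred until the session is joined and audio is connected. `TranscriptionStarter` and its methods are hypothetical, and the application calls `OnAudioConnected()` after `startAudio()` returns `ZoomVideoSDKErrors_Success`.

```cpp
#include <functional>
#include <utility>

// Hypothetical gate: starts transcription once the session is joined
// and audio is connected, in either order.
class TranscriptionStarter {
public:
    // start should return true on success, like StartTranscription()
    explicit TranscriptionStarter(std::function<bool()> start)
        : m_start(std::move(start)) {}

    void OnSessionJoined() { m_joined = true; TryStart(); }

    // The application calls this after startAudio() returns ZoomVideoSDKErrors_Success
    void OnAudioConnected() { m_audioReady = true; TryStart(); }

    // Resets state so the next session starts again
    void OnSessionLeft() { m_joined = m_audioReady = m_started = false; }

    bool Started() const { return m_started; }

private:
    void TryStart() {
        // A failed attempt leaves m_started false, so the next event retries
        if (m_joined && m_audioReady && !m_started) {
            m_started = m_start();
        }
    }

    std::function<bool()> m_start;
    bool m_joined = false;
    bool m_audioReady = false;
    bool m_started = false;
};
```

The class has no locking, so it assumes all three events arrive on the same thread.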

### Wrong Language

**Cause**: The configured spoken language does not match the language being spoken

**Fix**: Set the spoken language explicitly:
```cpp
auto languages = manager->GetAvailableLanguages();
for (auto lang : languages) {
    if (wcscmp(lang->getLTTLanguageID(), L"en") == 0) {
        manager->SetSpokenLanguage(lang);
        break;
    }
}
```
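The loop above does nothing when the language is missing from the list. A possible alternative walks an ordered list of preferences and reports when none match. `PickLanguage` is a hypothetical helper that matches on `getLTTLanguageID()`, using codes such as `en`.

```cpp
#include <string>
#include <vector>

// Hypothetical helper: returns the first available language in preference
// order, or nullptr if none match.
template <typename Lang>
Lang* PickLanguage(const std::vector<Lang*>& available,
                   const std::vector<std::wstring>& preferredIds) {
    for (const std::wstring& wanted : preferredIds) {
        for (Lang* lang : available) {
            if (!lang) continue;
            const wchar_t* id = lang->getLTTLanguageID();
            if (id && wanted == id) {
                return lang;
            }
        }
    }
    return nullptr;
}
```

Pass the result of `GetAvailableLanguages()` as `available`. A null return can then be logged, and `SetSpokenLanguage()` already rejects it.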

---

## Related Documentation

- [Raw Audio Capture](raw-audio-capture.md) - Alternative audio processing
- [Session Join Pattern](session-join-pattern.md) - Session setup
- [Delegate Methods](../references/delegate-methods.md) - Transcription callbacks
- [API Reference](../references/windows-reference.md) - Method signatures
