# Video Rendering with Canvas API

Complete working code for subscribing to and displaying video using the Canvas API.

## Overview

The Canvas API lets the SDK render video directly to your window. This is the **recommended approach** for standard video applications.

```
┌─────────────────────────────────────────────────────────────────┐
│                    VIDEO SUBSCRIPTION FLOW                      │
├─────────────────────────────────────────────────────────────────┤
│  onSessionJoin            → Subscribe to self video             │
│  onUserVideoStatusChanged → Subscribe to remote video (when ON) │
│  onUserLeave              → Unsubscribe and cleanup             │
└─────────────────────────────────────────────────────────────────┘
```
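
The flow above can be modeled without the SDK to show which event adds or removes a subscription. This is a minimal sketch: `UserId`, `SubscriptionTracker`, and `ExampleFlow` are hypothetical names, and a `std::set` stands in for real canvas subscriptions.

```cpp
#include <cassert>
#include <cstddef>
#include <set>

// Hypothetical stand-in for IZoomVideoSDKUser* (not an SDK type)
using UserId = int;

// Hypothetical model: records who would be subscribed after each event
class SubscriptionTracker {
public:
    explicit SubscriptionTracker(UserId self) : m_self(self) {}

    // Self video is subscribed once the session is joined
    void OnSessionJoin() { m_subscribed.insert(m_self); }

    // Remote video follows the on/off status; self is ignored here
    void OnUserVideoStatusChanged(UserId user, bool isOn) {
        if (user == m_self) return;
        if (isOn) {
            m_subscribed.insert(user);  // No-op if already subscribed
        } else {
            m_subscribed.erase(user);
        }
    }

    // Leaving always releases the subscription (no-op if there was none)
    void OnUserLeave(UserId user) { m_subscribed.erase(user); }

    bool IsSubscribed(UserId user) const { return m_subscribed.count(user) > 0; }
    std::size_t Count() const { return m_subscribed.size(); }

private:
    UserId m_self;
    std::set<UserId> m_subscribed;
};

// Usage: self joins, a remote user turns video on, then leaves
void ExampleFlow() {
    SubscriptionTracker tracker(/*self=*/1);
    tracker.OnSessionJoin();
    tracker.OnUserVideoStatusChanged(2, true);
    assert(tracker.Count() == 2);
    tracker.OnUserLeave(2);
    assert(!tracker.IsSubscribed(2));
}
```

There is deliberately no handler for a user joining: joining alone does not create a subscription.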

---

## Critical Rule

### Subscribe in onUserVideoStatusChanged, NOT onUserJoin

```cpp
// WRONG - Video may not be ready yet!
void onUserJoin(IZoomVideoSDKUserHelper* helper,
                IVideoSDKVector<IZoomVideoSDKUser*>* userList) override {
    for (int i = 0; i < userList->GetCount(); i++) {
        IZoomVideoSDKUser* user = userList->GetItem(i);
        // This returns Error 2 (Internal_Error) - video not ready!
        user->GetVideoCanvas()->subscribeWithView(hwnd, aspect, resolution);
    }
}

// CORRECT - Wait for video status change
void onUserVideoStatusChanged(IZoomVideoSDKVideoHelper* helper,
                               IVideoSDKVector<IZoomVideoSDKUser*>* userList) override {
    // g_sdk is the application's global IZoomVideoSDK* instance
    IZoomVideoSDKUser* myself = g_sdk->getSessionInfo()->getMyself();
    
    for (int i = 0; i < userList->GetCount(); i++) {
        IZoomVideoSDKUser* user = userList->GetItem(i);
        
        // Skip self (handled separately)
        if (user == myself) continue;
        
        // Check if video is actually on
        ZoomVideoSDKVideoStatus status = user->GetVideoPipe()->getVideoStatus();
        if (status.isOn) {
            // NOW it's safe to subscribe
            SubscribeToUser(user);
        } else {
            // Video turned off - unsubscribe
            UnsubscribeFromUser(user);
        }
    }
}
```

---

## Complete Working Code

### VideoCanvasManager.h

```cpp
#pragma once
#include <windows.h>
#include <map>
#include <vector>
#include "zoom_video_sdk_interface.h"

USING_ZOOM_VIDEO_SDK_NAMESPACE

class VideoCanvasManager {
public:
    VideoCanvasManager(HWND parentWindow, IZoomVideoSDK* sdk);
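    ~VideoCanvasManager();
    
    // Non-copyable: the manager owns its child windows
    VideoCanvasManager(const VideoCanvasManager&) = delete;
    VideoCanvasManager& operator=(const VideoCanvasManager&) = delete;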
    
    // Subscribe to self video
    void SubscribeToSelf();
    
    // Subscribe/unsubscribe to remote user
    void SubscribeToUser(IZoomVideoSDKUser* user);
    void UnsubscribeFromUser(IZoomVideoSDKUser* user);
    
    // Cleanup
    void UnsubscribeAll();
    
    // Layout
    void UpdateLayout();
    
private:
    HWND CreateVideoWindow();
    void DestroyVideoWindow(HWND hwnd);
    
    IZoomVideoSDK* m_sdk;
    HWND m_parentWindow;
    
    // Self video
    HWND m_selfVideoWindow;
    IZoomVideoSDKCanvas* m_selfCanvas;
    
    // Remote users: user -> window mapping
    std::map<IZoomVideoSDKUser*, HWND> m_userWindows;
    std::map<IZoomVideoSDKUser*, IZoomVideoSDKCanvas*> m_userCanvases;
};
```

### VideoCanvasManager.cpp

```cpp
#include "VideoCanvasManager.h"
#include <cmath>     // ceil, sqrt (used by UpdateLayout)
#include <iostream>

VideoCanvasManager::VideoCanvasManager(HWND parentWindow, IZoomVideoSDK* sdk)
    : m_parentWindow(parentWindow)
    , m_sdk(sdk)
    , m_selfVideoWindow(nullptr)
    , m_selfCanvas(nullptr) {
}

VideoCanvasManager::~VideoCanvasManager() {
    UnsubscribeAll();
}

HWND VideoCanvasManager::CreateVideoWindow() {
    // Create a child window for video rendering
    HWND hwnd = CreateWindowExW(
        0,
        L"STATIC",  // Simple static window class
        L"",
        WS_CHILD | WS_VISIBLE | WS_BORDER,
        0, 0, 320, 240,  // Size will be set by UpdateLayout()
        m_parentWindow,
        nullptr,
        GetModuleHandle(nullptr),
        nullptr
    );
    
    return hwnd;
}

void VideoCanvasManager::DestroyVideoWindow(HWND hwnd) {
    if (hwnd) {
        DestroyWindow(hwnd);
    }
}

void VideoCanvasManager::SubscribeToSelf() {
    IZoomVideoSDKSession* session = m_sdk->getSessionInfo();
    if (!session) return;
    
    IZoomVideoSDKUser* myself = session->getMyself();
    if (!myself) return;
    
    // Create window for self video
    if (!m_selfVideoWindow) {
        m_selfVideoWindow = CreateVideoWindow();
    }
    
    // Subscribe
    m_selfCanvas = myself->GetVideoCanvas();
    if (m_selfCanvas) {
        ZoomVideoSDKErrors err = m_selfCanvas->subscribeWithView(
            m_selfVideoWindow,
            ZoomVideoSDKVideoAspect_PanAndScan,
            ZoomVideoSDKResolution_Auto
        );
        
        if (err == ZoomVideoSDKErrors_Success) {
            std::cout << "Self video subscribed" << std::endl;
        } else {
            std::cout << "Self video subscribe failed: " << err << std::endl;
        }
    }
    
    UpdateLayout();
}

void VideoCanvasManager::SubscribeToUser(IZoomVideoSDKUser* user) {
    if (!user) return;
    
    // Skip if already subscribed
    if (m_userWindows.find(user) != m_userWindows.end()) {
        return;
    }
    
    // Check if video is on
    IZoomVideoSDKRawDataPipe* pipe = user->GetVideoPipe();
    if (!pipe || !pipe->getVideoStatus().isOn) {
        return;
    }
    
    // Create window for this user
    HWND hwnd = CreateVideoWindow();
    m_userWindows[user] = hwnd;
    
    // Subscribe to canvas
    IZoomVideoSDKCanvas* canvas = user->GetVideoCanvas();
    if (canvas) {
        ZoomVideoSDKErrors err = canvas->subscribeWithView(
            hwnd,
            ZoomVideoSDKVideoAspect_PanAndScan,
            ZoomVideoSDKResolution_Auto
        );
        
        if (err == ZoomVideoSDKErrors_Success) {
            m_userCanvases[user] = canvas;
            std::wcout << L"Subscribed to: " << user->getUserName() << std::endl;
        } else {
            std::wcout << L"Subscribe failed for: " << user->getUserName() 
                       << L" error: " << err << std::endl;
            // Cleanup on failure
            DestroyVideoWindow(hwnd);
            m_userWindows.erase(user);
        }
    }
    
    UpdateLayout();
}

void VideoCanvasManager::UnsubscribeFromUser(IZoomVideoSDKUser* user) {
    if (!user) return;
    
    auto it = m_userWindows.find(user);
    if (it == m_userWindows.end()) {
        return;
    }
    
    HWND hwnd = it->second;
    
    // Unsubscribe from canvas
    auto canvasIt = m_userCanvases.find(user);
    if (canvasIt != m_userCanvases.end()) {
        IZoomVideoSDKCanvas* canvas = canvasIt->second;
        if (canvas) {
            canvas->unSubscribeWithView(hwnd);
        }
        m_userCanvases.erase(canvasIt);
    }
    
    // Destroy window
    DestroyVideoWindow(hwnd);
    m_userWindows.erase(it);
    
    std::wcout << L"Unsubscribed from: " << user->getUserName() << std::endl;
    
    UpdateLayout();
}

void VideoCanvasManager::UnsubscribeAll() {
    // Unsubscribe self
    if (m_selfCanvas && m_selfVideoWindow) {
        m_selfCanvas->unSubscribeWithView(m_selfVideoWindow);
        DestroyVideoWindow(m_selfVideoWindow);
        m_selfVideoWindow = nullptr;
        m_selfCanvas = nullptr;
    }
    
    // Unsubscribe all remote users
    for (auto& pair : m_userCanvases) {
        IZoomVideoSDKCanvas* canvas = pair.second;
        IZoomVideoSDKUser* user = pair.first;
        
        auto windowIt = m_userWindows.find(user);
        if (windowIt != m_userWindows.end() && canvas) {
            canvas->unSubscribeWithView(windowIt->second);
        }
    }
    
    for (auto& pair : m_userWindows) {
        DestroyVideoWindow(pair.second);
    }
    
    m_userCanvases.clear();
    m_userWindows.clear();
}

void VideoCanvasManager::UpdateLayout() {
    RECT parentRect;
    GetClientRect(m_parentWindow, &parentRect);
    
    int totalVideos = (m_selfVideoWindow ? 1 : 0) + m_userWindows.size();
    if (totalVideos == 0) return;
    
    // Calculate grid dimensions
    int cols = (int)ceil(sqrt((double)totalVideos));
    int rows = (int)ceil((double)totalVideos / cols);
    
    int cellWidth = (parentRect.right - parentRect.left) / cols;
    int cellHeight = (parentRect.bottom - parentRect.top) / rows;
    
    int index = 0;
    
    // Position self video (top-left)
    if (m_selfVideoWindow) {
        int row = index / cols;
        int col = index % cols;
        SetWindowPos(m_selfVideoWindow, NULL,
                     col * cellWidth, row * cellHeight,
                     cellWidth, cellHeight,
                     SWP_NOZORDER);
        index++;
    }
    
    // Position remote videos
    for (auto& pair : m_userWindows) {
        HWND hwnd = pair.second;
        int row = index / cols;
        int col = index % cols;
        SetWindowPos(hwnd, NULL,
                     col * cellWidth, row * cellHeight,
                     cellWidth, cellHeight,
                     SWP_NOZORDER);
        index++;
    }
}
```
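
The grid math in `UpdateLayout()` is easier to check when separated from the Win32 calls. The sketch below uses the same formula (columns are the rounded-up square root of the tile count, filled row by row); `Cell` and `ComputeGrid` are hypothetical helpers, not part of the SDK.

```cpp
#include <cassert>
#include <cmath>
#include <vector>

// Hypothetical helper type: position and size of one video tile, in pixels
struct Cell {
    int x;
    int y;
    int width;
    int height;
};

// Hypothetical helper: lays out `count` equal tiles in a width x height area
std::vector<Cell> ComputeGrid(int count, int width, int height) {
    assert(count >= 0);
    std::vector<Cell> cells;
    if (count == 0) return cells;

    // cols = ceil(sqrt(count)), rows = ceil(count / cols)
    const int cols = static_cast<int>(std::ceil(std::sqrt(static_cast<double>(count))));
    const int rows = (count + cols - 1) / cols;

    // Integer division: leftover pixels stay unused at the right and bottom edges
    const int cellWidth = width / cols;
    const int cellHeight = height / rows;

    // Row-major order: index 0 is the top-left tile
    for (int index = 0; index < count; ++index) {
        cells.push_back({(index % cols) * cellWidth, (index / cols) * cellHeight,
                         cellWidth, cellHeight});
    }
    return cells;
}
```

For example, 5 videos in a 1200x800 client area give 3 columns and 2 rows of 400x400 tiles, and the fifth tile starts at (400, 400).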

### Using the Manager in a Delegate

```cpp
class MyDelegate : public IZoomVideoSDKDelegate {
private:
    VideoCanvasManager* m_videoManager;
    
public:
    MyDelegate(HWND parentWindow, IZoomVideoSDK* sdk) {
        m_videoManager = new VideoCanvasManager(parentWindow, sdk);
    }
    
    ~MyDelegate() {
        delete m_videoManager;
    }
    
    void onSessionJoin() override {
        // Subscribe to self video
        m_videoManager->SubscribeToSelf();
    }
    
    void onUserVideoStatusChanged(IZoomVideoSDKVideoHelper* helper,
                                   IVideoSDKVector<IZoomVideoSDKUser*>* userList) override {
        IZoomVideoSDKUser* myself = g_sdk->getSessionInfo()->getMyself();
        
        for (int i = 0; i < userList->GetCount(); i++) {
            IZoomVideoSDKUser* user = userList->GetItem(i);
            if (user == myself) continue;
            
            ZoomVideoSDKVideoStatus status = user->GetVideoPipe()->getVideoStatus();
            if (status.isOn) {
                m_videoManager->SubscribeToUser(user);
            } else {
                m_videoManager->UnsubscribeFromUser(user);
            }
        }
    }
    
    void onUserLeave(IZoomVideoSDKUserHelper* helper,
                     IVideoSDKVector<IZoomVideoSDKUser*>* userList) override {
        for (int i = 0; i < userList->GetCount(); i++) {
            m_videoManager->UnsubscribeFromUser(userList->GetItem(i));
        }
    }
    
    void onSessionLeave() override {
        m_videoManager->UnsubscribeAll();
    }
    
    // ... other callbacks
};
```

---

## Error Handling

### Subscribe Fail Callback

```cpp
void onVideoCanvasSubscribeFail(ZoomVideoSDKSubscribeFailReason reason,
                                 IZoomVideoSDKUser* user, void* handle) override {
    if (user) {
        std::wcout << L"Subscribe failed for: " << user->getUserName() 
                   << L" reason: " << reason << std::endl;
    }
    
    switch (reason) {
        case ZoomVideoSDKSubscribeFailReason_HasSubscribe1080POr720P:
            std::cout << "Already have a 1080p/720p subscription" << std::endl;
            break;
        case ZoomVideoSDKSubscribeFailReason_HasSubscribeExceededLimit:
            std::cout << "Subscription limit exceeded" << std::endl;
            break;
        case ZoomVideoSDKSubscribeFailReason_TooFrequentCall:
            std::cout << "Calling too frequently - add Sleep(200)" << std::endl;
            break;
        default:
            std::cout << "Unhandled subscribe fail reason: " << reason << std::endl;
            break;
    }
}
```
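
`Sleep(200)` blocks the calling thread, which freezes the window if that is the UI thread. One possible alternative is to queue subscribe calls and release at most one every 200 ms from a timer. This is a sketch, not an SDK feature: `SubscribePacer` is a hypothetical class, and it assumes `Enqueue` and `Tick` run on the same thread.

```cpp
#include <cassert>
#include <cstdint>
#include <functional>
#include <queue>
#include <utility>

// Hypothetical helper: spaces out queued calls instead of sleeping.
// Assumption: used from a single thread, so there is no locking.
class SubscribePacer {
public:
    explicit SubscribePacer(std::int64_t intervalMs = 200) : m_intervalMs(intervalMs) {
        assert(intervalMs > 0);
    }

    void Enqueue(std::function<void()> call) { m_pending.push(std::move(call)); }

    // Runs at most one queued call; returns true if a call was made.
    // nowMs is a monotonic timestamp in milliseconds supplied by the caller.
    bool Tick(std::int64_t nowMs) {
        if (m_pending.empty()) return false;
        if (m_hasRun && nowMs - m_lastRunMs < m_intervalMs) return false;

        // Pop before invoking so the call itself may safely Enqueue() again
        std::function<void()> call = std::move(m_pending.front());
        m_pending.pop();
        m_lastRunMs = nowMs;
        m_hasRun = true;
        call();
        return true;
    }

private:
    std::int64_t m_intervalMs;
    std::int64_t m_lastRunMs = 0;
    bool m_hasRun = false;
    std::queue<std::function<void()>> m_pending;
};
```

`Tick` could be driven from a `WM_TIMER` handler with `GetTickCount64()` as the timestamp. A user may leave while their call is still queued, so the queued call should confirm the user is still in the session before touching the pointer.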

### Subscribe Fail Reasons

| Code | Reason | Meaning / Solution |
|------|--------|--------------------|
| 0 | None | - |
| 1 | HasSubscribe1080POr720P | Already have a 1080p/720p subscription |
| 2 | HasSubscribeTwo720P | Max 2x 720p subscriptions |
| 3 | HasSubscribeExceededLimit | Too many subscriptions |
| 4 | HasSubscribeTwoShare | Max 2 share subscriptions |
| 5 | HasSubscribeVideo1080POr720PAndOneShare | Limit reached: a 1080p/720p video and one share are already subscribed |
| 6 | TooFrequentCall | Add `Sleep(200)` between calls |
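
The codes in this table can be grouped into a few recovery actions. The mapping below is one reasonable policy, assumed for illustration rather than prescribed by the SDK; `FailAction`, `ActionForFailReason`, and `ExamplePolicy` are hypothetical names.

```cpp
#include <cassert>

// Hypothetical recovery actions (not SDK types)
enum class FailAction { None, LowerResolution, ReleaseVideo, ReleaseShare, RetryLater, LogOnly };

// Assumed policy, keyed on the numeric codes from the table
FailAction ActionForFailReason(int code) {
    switch (code) {
        case 0:  // None
            return FailAction::None;
        case 1:  // HasSubscribe1080POr720P
        case 2:  // HasSubscribeTwo720P
        case 5:  // HasSubscribeVideo1080POr720PAndOneShare
            return FailAction::LowerResolution;
        case 3:  // HasSubscribeExceededLimit
            return FailAction::ReleaseVideo;
        case 4:  // HasSubscribeTwoShare
            return FailAction::ReleaseShare;
        case 6:  // TooFrequentCall
            return FailAction::RetryLater;
        default:  // A code not listed in the table
            return FailAction::LogOnly;
    }
}

// Usage: only the rate-limit failure is retried with unchanged arguments
void ExamplePolicy() {
    assert(ActionForFailReason(6) == FailAction::RetryLater);
    assert(ActionForFailReason(2) == FailAction::LowerResolution);
}
```

In application code, switch on the `ZoomVideoSDKSubscribeFailReason` enumerators instead of raw integers.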

---

## Aspect Ratio Options

| Option | Behavior | Use Case |
|--------|----------|----------|
| `ZoomVideoSDKVideoAspect_Original` | Letterbox/pillarbox | Show full video |
| `ZoomVideoSDKVideoAspect_FullFilled` | Fill, may crop | Full coverage |
| `ZoomVideoSDKVideoAspect_PanAndScan` | Smart crop | Balanced (recommended) |
| `ZoomVideoSDKVideoAspect_LetterBox` | Black bars | Preserve aspect |
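
The trade-off between black bars and cropping comes down to which side of the frame is matched to the window. The sketch below shows the generic geometry for both cases; it is not the SDK's internal scaling logic, and `PixelSize`, `FitInside`, and `FillAndCrop` are hypothetical names.

```cpp
#include <cassert>

// Hypothetical helper type (not an SDK type)
struct PixelSize {
    int width;
    int height;
};

// True if the frame's aspect ratio is wider than the view's.
// Cross-multiplication avoids floating-point comparison.
bool IsWider(PixelSize frame, PixelSize view) {
    assert(frame.width > 0 && frame.height > 0);
    return frame.width * view.height > view.width * frame.height;
}

// Letterbox/pillarbox: the whole frame is visible, bars fill the remainder
PixelSize FitInside(PixelSize frame, PixelSize view) {
    if (IsWider(frame, view)) {
        return {view.width, frame.height * view.width / frame.width};
    }
    return {frame.width * view.height / frame.height, view.height};
}

// Fill: the view is fully covered, the overflowing side is cropped
PixelSize FillAndCrop(PixelSize frame, PixelSize view) {
    if (IsWider(frame, view)) {
        return {frame.width * view.height / frame.height, view.height};
    }
    return {view.width, frame.height * view.width / frame.width};
}
```

For a 1280x720 frame in a 400x400 tile, `FitInside` gives 400x225 (bars above and below), while `FillAndCrop` gives 711x400 (left and right edges cut off).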

---

## Resolution Options

| Option | Resolution | Use Case |
|--------|------------|----------|
| `ZoomVideoSDKResolution_90P` | 160x90 | Thumbnails |
| `ZoomVideoSDKResolution_180P` | 320x180 | Small previews |
| `ZoomVideoSDKResolution_360P` | 640x360 | Standard |
| `ZoomVideoSDKResolution_720P` | 1280x720 | HD |
| `ZoomVideoSDKResolution_1080P` | 1920x1080 | Full HD |
| `ZoomVideoSDKResolution_Auto` | SDK chooses | Recommended |
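
If you need explicit control instead of `ZoomVideoSDKResolution_Auto`, one simple heuristic is to request the smallest resolution that covers the tile. This is a sketch under that assumption, not how `Auto` decides; `Resolution`, `Tier`, and `PickResolution` are hypothetical, and `allowHd` is an assumed flag for staying within the 720p/1080p subscription limits.

```cpp
#include <cassert>
#include <cstddef>

// Hypothetical mirror of the fixed ZoomVideoSDKResolution_* options
enum class Resolution { P90, P180, P360, P720, P1080 };

struct Tier {
    Resolution id;
    int width;
    int height;
};

// Sizes from the table, smallest first
constexpr Tier kTiers[] = {
    {Resolution::P90, 160, 90},
    {Resolution::P180, 320, 180},
    {Resolution::P360, 640, 360},
    {Resolution::P720, 1280, 720},
    {Resolution::P1080, 1920, 1080},
};

// Assumed heuristic: smallest tier that covers the tile, capped at 360p without HD
Resolution PickResolution(int tileWidth, int tileHeight, bool allowHd) {
    assert(tileWidth > 0 && tileHeight > 0);
    const std::size_t cap = allowHd ? 4 : 2;  // Index of 1080p or 360p

    for (std::size_t i = 0; i < cap; ++i) {
        if (kTiers[i].width >= tileWidth && kTiers[i].height >= tileHeight) {
            return kTiers[i].id;
        }
    }
    return kTiers[cap].id;  // No smaller tier covers the tile
}
```

Passing `allowHd = true` only for the largest tile keeps HD subscriptions for the video that benefits most from them.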

---

## Related Documentation

- [Canvas vs Raw Data](../concepts/canvas-vs-raw-data.md) - Rendering approach comparison
- [Raw Video Capture](raw-video-capture.md) - For custom processing
- [Singleton Hierarchy](../concepts/singleton-hierarchy.md) - Canvas/Pipe navigation
- [Common Issues](../troubleshooting/common-issues.md) - Error codes

---

**TL;DR**: Subscribe to self in `onSessionJoin`. Subscribe to remote users in `onUserVideoStatusChanged` when their video status `isOn` is `true`, and unsubscribe when it is `false`. Unsubscribe departing users in `onUserLeave` and everyone in `onSessionLeave`.
