# Delegate Methods Reference

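Complete list of the `IZoomVideoSDKDelegate` callback methods. **All 80+ methods must be implemented**, even if the body is empty: any callback left unimplemented keeps your delegate class abstract, so it cannot be instantiated.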

> **Note**: The callback count has grown significantly in SDK v2.4.x with additions for subsessions (breakout rooms), broadcast streaming, whiteboard, RTMS, and enhanced annotation support.
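
The minimal sketch here illustrates why empty overrides are still required, assuming the callbacks are declared pure virtual. `IDelegate`, `LeaveReason`, `PartialDelegate`, and `FullDelegate` are hypothetical stand-ins, not SDK types; only the callback names come from the SDK interface.

```cpp
#include <type_traits>

// Hypothetical stand-in for ZoomVideoSDKSessionLeaveReason.
enum class LeaveReason { ByUser, KickedByHost };

// Hypothetical three-callback stand-in for IZoomVideoSDKDelegate.
// Assumption: every callback is pure virtual.
class IDelegate {
public:
    virtual ~IDelegate() = default;
    virtual void onSessionJoin() = 0;
    virtual void onSessionLeave() = 0;
    virtual void onSessionLeave(LeaveReason reason) = 0;
};

// Omits the onSessionLeave(LeaveReason) overload, so it stays abstract.
class PartialDelegate : public IDelegate {
public:
    void onSessionJoin() override {}
    void onSessionLeave() override {}
};

// Overrides every callback; empty bodies are enough.
class FullDelegate : public IDelegate {
public:
    void onSessionJoin() override {}
    void onSessionLeave() override {}
    void onSessionLeave(LeaveReason) override {}
};

static_assert(std::is_abstract<PartialDelegate>::value,
              "one missing overload keeps the class abstract");
static_assert(!std::is_abstract<FullDelegate>::value,
              "all callbacks are overridden, so it can be instantiated");
```

Overloads count separately: implementing one `onSessionLeave` does not satisfy the other. With MSVC, instantiating an abstract class is reported as error C2259.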

---

## Quick Template

Copy this template and add your implementation:

```cpp
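#include <windows.h>

// Assumed header and namespace macro names; verify them against your SDK package
#include "zoom_video_sdk_delegate_interface.h"

USING_ZOOM_VIDEO_SDK_NAMESPACE

class MyDelegate : public IZoomVideoSDKDelegate {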
public:
    // ═══════════════════════════════════════════════════════════════════════
    // SESSION LIFECYCLE
    // ═══════════════════════════════════════════════════════════════════════
    
    void onSessionJoin() override {
        // Called after you successfully join the session
    }
    
    void onSessionLeave() override {
        // Called after you leave the session (overload without a reason)
    }
    
    void onSessionLeave(ZoomVideoSDKSessionLeaveReason reason) override {
        // Called after you leave the session (overload with a reason)
    }
    
    void onError(ZoomVideoSDKErrors errorCode, int detailErrorCode) override {
        // Called on SDK errors
    }
    
    void onSessionNeedPassword(IZoomVideoSDKPasswordHandler* handler) override {
        // Called when session requires password
    }
    
    void onSessionPasswordWrong(IZoomVideoSDKPasswordHandler* handler) override {
        // Called when password is incorrect
    }
    
    // ═══════════════════════════════════════════════════════════════════════
    // USER EVENTS
    // ═══════════════════════════════════════════════════════════════════════
    
    void onUserJoin(IZoomVideoSDKUserHelper* helper,
                    IVideoSDKVector<IZoomVideoSDKUser*>* userList) override {
        // Called when users join session
    }
    
    void onUserLeave(IZoomVideoSDKUserHelper* helper,
                     IVideoSDKVector<IZoomVideoSDKUser*>* userList) override {
        // Called when users leave session
    }
    
    void onUserHostChanged(IZoomVideoSDKUserHelper* helper,
                           IZoomVideoSDKUser* user) override {
        // Called when host changes
    }
    
    void onUserManagerChanged(IZoomVideoSDKUser* user) override {
        // Called when manager status changes
    }
    
    void onUserNameChanged(IZoomVideoSDKUser* user) override {
        // Called when user name changes
    }
    
    // ═══════════════════════════════════════════════════════════════════════
    // VIDEO EVENTS
    // ═══════════════════════════════════════════════════════════════════════
    
    void onUserVideoStatusChanged(IZoomVideoSDKVideoHelper* helper,
                                  IVideoSDKVector<IZoomVideoSDKUser*>* userList) override {
        // IMPORTANT: Subscribe to video here, not in onUserJoin
    }
    
    void onSpotlightVideoChanged(IZoomVideoSDKVideoHelper* helper,
                                 IVideoSDKVector<IZoomVideoSDKUser*>* userList) override {
        // Called when spotlight changes
    }
    
    void onVideoCanvasSubscribeFail(ZoomVideoSDKSubscribeFailReason reason,
                                    IZoomVideoSDKUser* user, void* handle) override {
        // Called when video subscription fails
    }
    
    void onVideoAlphaChannelStatusChanged(bool isAlphaModeOn) override {
        // Called when alpha channel mode changes
    }
    
    // ═══════════════════════════════════════════════════════════════════════
    // AUDIO EVENTS
    // ═══════════════════════════════════════════════════════════════════════
    
    void onUserAudioStatusChanged(IZoomVideoSDKAudioHelper* helper,
                                  IVideoSDKVector<IZoomVideoSDKUser*>* userList) override {
        // Called when audio status changes (mute/unmute)
    }
    
    void onUserActiveAudioChanged(IZoomVideoSDKAudioHelper* helper,
                                  IVideoSDKVector<IZoomVideoSDKUser*>* userList) override {
        // Called when active speaker changes
    }
    
    void onHostAskUnmute() override {
        // Called when host requests you to unmute
    }
    
    // ═══════════════════════════════════════════════════════════════════════
    // RAW AUDIO EVENTS
    // ═══════════════════════════════════════════════════════════════════════
    
    void onMixedAudioRawDataReceived(AudioRawData* data) override {
        // Called with mixed audio from all participants
    }
    
    void onOneWayAudioRawDataReceived(AudioRawData* data,
                                      IZoomVideoSDKUser* user) override {
        // Called with audio from specific user
    }
    
    void onSharedAudioRawDataReceived(AudioRawData* data) override {
        // Called with shared audio
    }
    
    // ═══════════════════════════════════════════════════════════════════════
    // SHARE EVENTS
    // ═══════════════════════════════════════════════════════════════════════
    
    void onUserShareStatusChanged(IZoomVideoSDKShareHelper* helper,
                                  IZoomVideoSDKUser* user,
                                  IZoomVideoSDKShareAction* shareAction) override {
        // Called when share status changes - use shareAction to subscribe
    }
    
    void onShareContentChanged(IZoomVideoSDKShareHelper* helper,
                               IZoomVideoSDKUser* user,
                               IZoomVideoSDKShareAction* shareAction) override {
        // Called when share content type changes
    }
    
    void onFailedToStartShare(IZoomVideoSDKShareHelper* helper,
                              IZoomVideoSDKUser* user) override {
        // Called when share fails to start
    }
    
    void onShareContentSizeChanged(IZoomVideoSDKShareHelper* helper,
                                   IZoomVideoSDKUser* user,
                                   IZoomVideoSDKShareAction* shareAction) override {
        // Called when share size changes
    }
    
    void onShareCanvasSubscribeFail(IZoomVideoSDKUser* user, void* handle,
                                    IZoomVideoSDKShareAction* shareAction) override {
        // Called when share subscription fails
    }
    
    // ═══════════════════════════════════════════════════════════════════════
    // CHAT EVENTS
    // ═══════════════════════════════════════════════════════════════════════
    
    void onChatNewMessageNotify(IZoomVideoSDKChatHelper* helper,
                                IZoomVideoSDKChatMessage* messageItem) override {
        // Called when a new chat message is received
    }
    
    void onChatMsgDeleteNotification(IZoomVideoSDKChatHelper* helper,
                                     const zchar_t* msgID,
                                     ZoomVideoSDKChatMessageDeleteType deleteBy) override {
        // Called when a chat message is deleted
    }
    
    void onChatPrivilegeChanged(IZoomVideoSDKChatHelper* helper,
                                ZoomVideoSDKChatPrivilegeType privilege) override {
        // Called when chat privilege changes
    }
    
    // ═══════════════════════════════════════════════════════════════════════
    // COMMAND CHANNEL EVENTS
    // ═══════════════════════════════════════════════════════════════════════
    
    void onCommandReceived(IZoomVideoSDKUser* sender, const zchar_t* strCmd) override {
        // Called when a command is received
    }
    
    void onCommandChannelConnectResult(bool isSuccess) override {
        // Called with the result of the command channel connection attempt
    }
    
    // ═══════════════════════════════════════════════════════════════════════
    // RECORDING EVENTS
    // ═══════════════════════════════════════════════════════════════════════
    
    void onCloudRecordingStatus(RecordingStatus status,
                                IZoomVideoSDKRecordingConsentHandler* handler) override {
        // Called when cloud recording status changes
    }
    
    void onUserRecordingConsent(IZoomVideoSDKUser* user) override {
        // Called when user gives recording consent
    }
    
    // ═══════════════════════════════════════════════════════════════════════
    // LIVE STREAM EVENTS
    // ═══════════════════════════════════════════════════════════════════════
    
    void onLiveStreamStatusChanged(IZoomVideoSDKLiveStreamHelper* helper,
                                   ZoomVideoSDKLiveStreamStatus status) override {
        // Called when live stream status changes
    }
    
    // ═══════════════════════════════════════════════════════════════════════
    // LIVE TRANSCRIPTION EVENTS
    // ═══════════════════════════════════════════════════════════════════════
    
    void onLiveTranscriptionStatus(ZoomVideoSDKLiveTranscriptionStatus status) override {
        // Called when transcription status changes
    }
    
    void onLiveTranscriptionMsgInfoReceived(ILiveTranscriptionMessageInfo* info) override {
        // Called when a transcription message is received
    }
    
    void onOriginalLanguageMsgReceived(ILiveTranscriptionMessageInfo* info) override {
        // Called when an original-language message is received
    }
    
    void onLiveTranscriptionMsgError(ILiveTranscriptionLanguage* spokenLanguage,
                                     ILiveTranscriptionLanguage* transcriptLanguage) override {
        // Called on transcription error
    }
    
    // ═══════════════════════════════════════════════════════════════════════
    // PHONE EVENTS
    // ═══════════════════════════════════════════════════════════════════════
    
    void onInviteByPhoneStatus(PhoneStatus status, PhoneFailedReason reason) override {
        // Called when phone invite status changes
    }
    
    void onCalloutJoinSuccess(IZoomVideoSDKUser* user, const zchar_t* phoneNumber) override {
        // Called when callout user joins
    }
    
    // ═══════════════════════════════════════════════════════════════════════
    // CAMERA CONTROL EVENTS
    // ═══════════════════════════════════════════════════════════════════════
    
    void onCameraControlRequestResult(IZoomVideoSDKUser* user, bool isApproved) override {
        // Called with the result (approved or not) of a camera control request
    }
    
    void onCameraControlRequestReceived(IZoomVideoSDKUser* user,
                                        ZoomVideoSDKCameraControlRequestType requestType,
                                        IZoomVideoSDKCameraControlRequestHandler* handler) override {
        // Called when a camera control request is received
    }
    
    // ═══════════════════════════════════════════════════════════════════════
    // REMOTE CONTROL EVENTS
    // ═══════════════════════════════════════════════════════════════════════
    
    void onRemoteControlStatus(IZoomVideoSDKUser* user,
                               IZoomVideoSDKShareAction* shareAction,
                               ZoomVideoSDKRemoteControlStatus status) override {
        // Called when remote control status changes
    }
    
    void onRemoteControlRequestReceived(IZoomVideoSDKUser* user,
                                        IZoomVideoSDKShareAction* shareAction,
                                        IZoomVideoSDKRemoteControlRequestHandler* handler) override {
        // Called when a remote control request is received
    }
    
    void onRemoteControlServiceInstallResult(bool bSuccess) override {
        // Called with the result of the remote control service installation
    }
    
    // ═══════════════════════════════════════════════════════════════════════
    // MULTI-CAMERA EVENTS
    // ═══════════════════════════════════════════════════════════════════════
    
    void onMultiCameraStreamStatusChanged(ZoomVideoSDKMultiCameraStreamStatus status,
                                          IZoomVideoSDKUser* user,
                                          IZoomVideoSDKRawDataPipe* pipe) override {
        // Called when multi-camera stream status changes
    }
    
    // ═══════════════════════════════════════════════════════════════════════
    // DEVICE EVENTS
    // ═══════════════════════════════════════════════════════════════════════
    
    void onMicSpeakerVolumeChanged(unsigned int micVolume,
                                   unsigned int speakerVolume) override {
        // Called when mic/speaker volume changes
    }
    
    void onAudioDeviceStatusChanged(ZoomVideoSDKAudioDeviceType type,
                                    ZoomVideoSDKAudioDeviceStatus status) override {
        // Called when audio device status changes
    }
    
    void onTestMicStatusChanged(ZoomVideoSDK_TESTMIC_STATUS status) override {
        // Called when test mic status changes
    }
    
    void onSelectedAudioDeviceChanged() override {
        // Called when selected audio device changes
    }
    
    void onCameraListChanged() override {
        // Called when camera list changes
    }
    
    // ═══════════════════════════════════════════════════════════════════════
    // NETWORK EVENTS
    // ═══════════════════════════════════════════════════════════════════════
    
    void onUserVideoNetworkStatusChanged(ZoomVideoSDKNetworkStatus status,
                                         IZoomVideoSDKUser* user) override {
        // Called when video network status changes
    }
    
    void onProxyDetectComplete() override {
        // Called when proxy detection completes
    }
    
    void onProxySettingNotification(IZoomVideoSDKProxySettingHandler* handler) override {
        // Called when a proxy settings notification is received
    }
    
    void onSSLCertVerifiedFailNotification(IZoomVideoSDKSSLCertificateInfo* info) override {
        // Called when SSL cert verification fails
    }
    
    // ═══════════════════════════════════════════════════════════════════════
    // CRC EVENTS
    // ═══════════════════════════════════════════════════════════════════════
    
    void onCallCRCDeviceStatusChanged(ZoomVideoSDKCRCCallStatus status) override {
        // Called when CRC device status changes
    }
    
    // ═══════════════════════════════════════════════════════════════════════
    // ANNOTATION EVENTS
    // ═══════════════════════════════════════════════════════════════════════
    
    void onAnnotationHelperCleanUp(IZoomVideoSDKAnnotationHelper* helper) override {
        // Called when the annotation helper is cleaned up
    }
    
    void onAnnotationPrivilegeChange(IZoomVideoSDKUser* user,
                                     IZoomVideoSDKShareAction* shareAction) override {
        // Called when annotation privilege changes
    }
    
    void onAnnotationHelperActived(void* handle) override {
        // Called when the annotation helper is activated
    }
    
    // ═══════════════════════════════════════════════════════════════════════
    // FILE TRANSFER EVENTS
    // ═══════════════════════════════════════════════════════════════════════
    
    void onSendFileStatus(IZoomVideoSDKSendFile* file,
                          const FileTransferStatus& status) override {
        // Called when send file status changes
    }
    
    void onReceiveFileStatus(IZoomVideoSDKReceiveFile* file,
                             const FileTransferStatus& status) override {
        // Called when receive file status changes
    }
    
    // ═══════════════════════════════════════════════════════════════════════
    // INCOMING LIVE STREAM EVENTS
    // ═══════════════════════════════════════════════════════════════════════
    
    void onBindIncomingLiveStreamResponse(bool bSuccess, const zchar_t* strStreamKeyID) override {
        // Called with the response to a request to bind an incoming live stream
    }
    
    void onUnbindIncomingLiveStreamResponse(bool bSuccess, const zchar_t* strStreamKeyID) override {
        // Called with the response to a request to unbind an incoming live stream
    }
    
    void onIncomingLiveStreamStatusResponse(bool bSuccess,
                                            IVideoSDKVector<IncomingLiveStreamStatus>* list) override {
        // Called with the response to an incoming live stream status query
    }
    
    void onStartIncomingLiveStreamResponse(bool bSuccess, const zchar_t* strStreamKeyID) override {
        // Called with the response to a request to start an incoming live stream
    }
    
    void onStopIncomingLiveStreamResponse(bool bSuccess, const zchar_t* strStreamKeyID) override {
        // Called with the response to a request to stop an incoming live stream
    }
    
    // ═══════════════════════════════════════════════════════════════════════
    // SHARE SETTING & CONTENT EVENTS
    // ═══════════════════════════════════════════════════════════════════════
    
    void onShareSettingChanged(ZoomVideoSDKShareSetting setting) override {
        // Called when share settings change
    }
    
    void onUnsharingWindowsChanged(IVideoSDKVector<void*>* windowsList,
                                   IZoomVideoSDKShareHelper* pShareHelper,
                                   IZoomVideoSDKUser* pUser,
                                   IZoomVideoSDKShareAction* pShareAction) override {
        // Called when list of unsharing windows changes (macOS only)
    }
    
    void onSharingActiveMonitorChanged(IVideoSDKVector<void*>* monitorIDs,
                                       IZoomVideoSDKShareHelper* pShareHelper,
                                       IZoomVideoSDKUser* pUser,
                                       IZoomVideoSDKShareAction* pShareAction) override {
        // Called when the set of active monitors displaying the share changes
    }
    
    // ═══════════════════════════════════════════════════════════════════════
    // AUDIO LEVEL & NETWORK EVENTS (NEW)
    // ═══════════════════════════════════════════════════════════════════════
    
    void onAudioLevelChanged(unsigned int level, bool bAudioSharing,
                            IZoomVideoSDKUser* pUser) override {
        // Called when audio level changes (range 0-9)
    }
    
    void onUserNetworkStatusChanged(ZoomVideoSDKDataType type,
                                    ZoomVideoSDKNetworkStatus level,
                                    IZoomVideoSDKUser* pUser) override {
        // Called when network status changes for specific data type
    }
    
    void onUserOverallNetworkStatusChanged(ZoomVideoSDKNetworkStatus level,
                                           IZoomVideoSDKUser* pUser) override {
        // Called when overall network status changes
    }
    
    void onShareNetworkStatusChanged(ZoomVideoSDKNetworkStatus shareNetworkStatus,
                                     bool isSendingShare) override {
        // Called when share network status changes (deprecated)
    }
    
    // ═══════════════════════════════════════════════════════════════════════
    // LIVE TRANSCRIPTION EVENTS (ADDITIONAL)
    // ═══════════════════════════════════════════════════════════════════════
    
    void onSpokenLanguageChanged(ILiveTranscriptionLanguage* spokenLanguage) override {
        // Called when spoken language changes
    }
    
    // ═══════════════════════════════════════════════════════════════════════
    // ANNOTATION EVENTS (ADDITIONAL)
    // ═══════════════════════════════════════════════════════════════════════
    
    void onAnnotationToolTypeChanged(IZoomVideoSDKAnnotationHelper* helper,
                                     void* handle,
                                     ZoomVideoSDKAnnotationToolType toolType) override {
        // Called when annotation tool type changes
    }
    
    // ═══════════════════════════════════════════════════════════════════════
    // WHITEBOARD EVENTS
    // ═══════════════════════════════════════════════════════════════════════
    
    void onUserWhiteboardShareStatusChanged(IZoomVideoSDKUser* user,
                                            IZoomVideoSDKWhiteboardHelper* helper) override {
        // Called when whiteboard share status changes
    }
    
    void onWhiteboardExported(ZoomVideoSDKExportFormat format,
                              unsigned char* data, long length) override {
        // Called when whiteboard export completes
    }
    
    // ═══════════════════════════════════════════════════════════════════════
    // SUBSESSION (BREAKOUT ROOM) EVENTS
    // ═══════════════════════════════════════════════════════════════════════
    
    void onSubSessionStatusChanged(ZoomVideoSDKSubSessionStatus status,
                                   IVideoSDKVector<ISubSessionKit*>* pSubSessionKitList) override {
        // Called when subsession status changes
    }
    
    void onSubSessionManagerHandle(IZoomVideoSDKSubSessionManager* pManager) override {
        // Called when user gains subsession manager privilege
    }
    
    void onSubSessionParticipantHandle(IZoomVideoSDKSubSessionParticipant* pParticipant) override {
        // Called when user gains/loses subsession participant privileges
    }
    
    void onSubSessionUsersUpdate(ISubSessionKit* pSubSessionKit) override {
        // Called when subsession users are updated
    }
    
    void onBroadcastMessageFromMainSession(const zchar_t* sMessage,
                                           const zchar_t* sUserName) override {
        // Called when receiving broadcast message from main session
    }
    
    void onSubSessionUserHelpRequest(ISubSessionUserHelpRequestHandler* pHandler) override {
        // Called when receiving help request from subsession
    }
    
    void onSubSessionUserHelpRequestResult(ZoomVideoSDKUserHelpRequestResult eResult) override {
        // Called with help request result
    }
    
    // ═══════════════════════════════════════════════════════════════════════
    // BROADCAST STREAMING EVENTS
    // ═══════════════════════════════════════════════════════════════════════
    
    void onStartBroadcastResponse(bool bSuccess, const zchar_t* channelID) override {
        // Called with the response to a start-broadcast request
    }
    
    void onStopBroadcastResponse(bool bSuccess) override {
        // Called with the response to a stop-broadcast request
    }
    
    void onGetBroadcastControlStatus(bool bSuccess,
                                     ZoomVideoSDKBroadcastControlStatus status) override {
        // Called with the response to a broadcast control status query
    }
    
    void onStreamingJoinStatusChanged(ZoomVideoSDKStreamingJoinStatus status) override {
        // Called when viewer's join status changes
    }
    
    // ═══════════════════════════════════════════════════════════════════════
    // RTMS (REAL-TIME MEDIA STREAMS) EVENTS
    // ═══════════════════════════════════════════════════════════════════════
    
    void onRealTimeMediaStreamsStatus(RealTimeMediaStreamsStatus status) override {
        // Called when RTMS status changes
    }
    
    void onRealTimeMediaStreamsFail(RealTimeMediaStreamsFailReason failReason) override {
        // Called when RTMS fails
    }
    
    // ═══════════════════════════════════════════════════════════════════════
    // CANVAS SNAPSHOT EVENTS
    // ═══════════════════════════════════════════════════════════════════════
    
    void onCanvasSnapshotTaken(IZoomVideoSDKUser* pUser, bool isShare) override {
        // Called when canvas snapshot is taken successfully
    }
    
    void onCanvasSnapshotIncompatible(IZoomVideoSDKUser* pUser) override {
        // Called when snapshot cannot be taken due to compatibility
    }
};
```
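
One way to keep the empty overrides out of application code is to leave the template as a no-op base class and derive from it, overriding only the callbacks you use. This is a general C++ pattern rather than an SDK requirement. In this sketch, `IDelegate`, `LeaveReason`, `DelegateBase`, `AppDelegate`, and `simulateSession` are hypothetical names, and `onError` takes plain `int` codes for simplicity.

```cpp
#include <cassert>
#include <string>
#include <vector>

// Hypothetical stand-ins for the SDK enum and delegate interface.
enum class LeaveReason { ByUser, KickedByHost };

class IDelegate {
public:
    virtual ~IDelegate() = default;
    virtual void onSessionJoin() = 0;
    virtual void onSessionLeave() = 0;
    virtual void onSessionLeave(LeaveReason reason) = 0;
    virtual void onError(int errorCode, int detailErrorCode) = 0;
};

// Plays the role of the template: every callback gets an empty body.
class DelegateBase : public IDelegate {
public:
    void onSessionJoin() override {}
    void onSessionLeave() override {}
    void onSessionLeave(LeaveReason) override {}
    void onError(int, int) override {}
};

// Application delegate: overrides only the callbacks it cares about.
class AppDelegate : public DelegateBase {
public:
    // Without this, overriding one overload hides the no-argument one.
    using DelegateBase::onSessionLeave;

    void onSessionJoin() override { events.push_back("join"); }
    void onSessionLeave(LeaveReason) override { events.push_back("leave"); }

    std::vector<std::string> events;
};

// Hypothetical driver that invokes the callbacks through the interface.
std::vector<std::string> simulateSession() {
    AppDelegate app;
    IDelegate& delegate = app;
    delegate.onSessionJoin();                      // records "join"
    delegate.onError(1, 2);                        // falls through to the no-op
    delegate.onSessionLeave(LeaveReason::ByUser);  // records "leave"
    app.onSessionLeave();                          // no-op, visible via `using`
    assert(app.events.size() == 2);
    return app.events;
}
```

With this layout, an SDK upgrade that adds callbacks should only require new empty overrides in the base class.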

---

## Most Important Callbacks

| Callback | When to Use |
|----------|-------------|
| `onSessionJoin` | Start audio/video, subscribe to your own video |
| `onSessionLeave` | Clean up resources |
| `onError` | Handle errors |
| `onUserJoin` | Track new users (but don't subscribe to video here!) |
| `onUserLeave` | Clean up user resources |
| `onUserVideoStatusChanged` | **Subscribe to video here** |
| `onUserAudioStatusChanged` | Track mute/unmute |
| `onChatNewMessageNotify` | Handle chat messages |
| `onUserShareStatusChanged` | Subscribe to screen share |
| `onVideoCanvasSubscribeFail` | Handle subscription failures |
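
The division of work in this table can be sketched as bookkeeping: record users on join, subscribe only when video status changes, and clean up on failure or leave. `User`, its `videoOn` flag, `VideoSubscriptionTracker`, and `simulateUser` are hypothetical; the actual SDK subscribe and unsubscribe calls are left as comments.

```cpp
#include <cassert>
#include <set>
#include <string>
#include <vector>

// Hypothetical stand-in for IZoomVideoSDKUser and its video status.
struct User {
    std::string id;
    bool videoOn;
};

// Hypothetical helper that a delegate could forward its callbacks to.
class VideoSubscriptionTracker {
public:
    // Track new users only; no video subscription here.
    void onUserJoin(const std::vector<User>& users) {
        for (const auto& user : users) roster_.insert(user.id);
    }

    // Subscribe when video is on, unsubscribe when it is off.
    void onUserVideoStatusChanged(const std::vector<User>& users) {
        for (const auto& user : users) {
            if (user.videoOn) {
                subscribe(user.id);
            } else {
                unsubscribe(user.id);
            }
        }
    }

    // Forget the failed subscription so a later status change can retry it.
    void onVideoCanvasSubscribeFail(const User& user) { subscribed_.erase(user.id); }

    // Release per-user state.
    void onUserLeave(const std::vector<User>& users) {
        for (const auto& user : users) {
            unsubscribe(user.id);
            roster_.erase(user.id);
        }
    }

    bool isPresent(const std::string& id) const { return roster_.count(id) > 0; }
    bool isSubscribed(const std::string& id) const { return subscribed_.count(id) > 0; }

private:
    void subscribe(const std::string& id) {
        if (subscribed_.insert(id).second) {
            // Newly added: the SDK subscribe call would go here.
        }
    }

    void unsubscribe(const std::string& id) {
        if (subscribed_.erase(id) > 0) {
            // Was subscribed: the SDK unsubscribe call would go here.
        }
    }

    std::set<std::string> roster_;
    std::set<std::string> subscribed_;
};

// Usage: one user joins, turns video on, then leaves.
void simulateUser() {
    VideoSubscriptionTracker tracker;
    User alice{"alice", false};

    tracker.onUserJoin({alice});
    assert(tracker.isPresent("alice") && !tracker.isSubscribed("alice"));

    alice.videoOn = true;
    tracker.onUserVideoStatusChanged({alice});
    assert(tracker.isSubscribed("alice"));

    tracker.onUserLeave({alice});
    assert(!tracker.isPresent("alice") && !tracker.isSubscribed("alice"));
}
```

Keeping subscriptions in a set makes repeated status callbacks harmless, since a user who is already subscribed is not subscribed twice.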

---

## Related Documentation

- [SDK Architecture Pattern](../concepts/sdk-architecture-pattern.md) - Event-driven design
- [Video Rendering](../examples/video-rendering.md) - Using video callbacks
- [Build Errors](../troubleshooting/build-errors.md) - Abstract class errors
- [API Reference](windows-reference.md) - Full method signatures

---

**TL;DR**: Copy the template above and keep every method, even the empty ones. For basic functionality, fill in the session, user, video, and audio callbacks first.
