# Official Sample Applications

Reference guide for Zoom Video SDK Windows sample applications.

**Official Repository**: https://github.com/zoom/videosdk-windows-rawdata-sample

---

## Sample Overview

| Sample | Description | Key Features |
|--------|-------------|--------------|
| **VSDK_SkeletonDemo** | Minimal session join | Simplest starting point |
| **VSDK_getRawVideo** | Capture raw video | YUV420 frame extraction |
| **VSDK_getRawAudio** | Capture raw audio | PCM audio extraction |
| **VSDK_getRawShare** | Capture screen share | Share content capture |
| **VSDK_sendRawVideo** | Send custom video | Virtual camera injection |
| **VSDK_sendRawAudio** | Send custom audio | Virtual microphone injection |
| **VSDK_sendRawShare** | Send custom share | Custom screen share source |
| **VSDK_CloudRecording** | Cloud recording | Start/stop cloud recording |
| **VSDK_CommandChannel** | Custom messaging | Send/receive custom commands |
| **VSDK_CallIn** | PSTN dial-in | Phone dial-in support |
| **VSDK_Callout** | PSTN dial-out | Phone dial-out support |
| **VSDK_ServiceQuality** | Network statistics | Quality monitoring |
| **VSDK_TranscriptionAndTranslation** | Live transcription | Real-time captions |
| **VSDK_MultiStreamVideo** | Multiple video streams | Multi-camera support |
| **VSDK_PreviewCameraAndMicrophone** | Device preview | Pre-join device testing |
| **VSDK_Share2ndCameraAsMultiCam** | Secondary camera | Multi-camera sharing |
| **VSDK_Share2ndCameraAsShareScreenDemo** | Camera as share | Camera content sharing |
| **VSDK_ShareScreenPreprocessorDemo** | Share preprocessing | Custom share processing |
| **VSDK_RTMSDemo** | Real-time messaging | RTMS integration |
| **VSDK_DuilibDemo2** | Full UI demo | Complete GUI application |

---

## Recommended Learning Path

### 1. Start Here: VSDK_SkeletonDemo

Minimal code to join a session. Demonstrates:
- SDK initialization
- JWT authentication
- Session join/leave
- Windows message loop
- Basic delegate implementation

**Key patterns to learn:**
```cpp
// 1. Create SDK
IZoomVideoSDK* sdk = CreateZoomVideoSDKObj();

// 2. Initialize
ZoomVideoSDKInitParams params;
params.domain = L"https://zoom.us";
sdk->initialize(params);

// 3. Add delegate
sdk->addListener(myDelegate);

// 4. Join session
ZoomVideoSDKSessionContext ctx;
ctx.sessionName = L"session";
ctx.token = L"jwt";
ctx.audioOption.connect = false;
sdk->joinSession(ctx);

// 5. Message loop (CRITICAL)
while (running) {
    MSG msg;
    while (PeekMessage(&msg, NULL, 0, 0, PM_REMOVE)) {
        TranslateMessage(&msg);
        DispatchMessage(&msg);
    }
    Sleep(10);
}
```

### 2. Video Capture: VSDK_getRawVideo

Capture raw YUV420 video frames. Demonstrates:
- `IZoomVideoSDKRawDataPipeDelegate` implementation
- `onRawDataFrameReceived()` callback
- YUV buffer extraction (Y, U, V planes)
- Resolution and rotation handling

**Key patterns:**
```cpp
class VideoCapture : public IZoomVideoSDKRawDataPipeDelegate {
    void onRawDataFrameReceived(YUVRawDataI420* data) override {
        int width = data->GetStreamWidth();
        int height = data->GetStreamHeight();
        char* yBuffer = data->GetYBuffer();
        char* uBuffer = data->GetUBuffer();
        char* vBuffer = data->GetVBuffer();
        // Process frames...
    }
};

// Subscribe
IZoomVideoSDKRawDataPipe* pipe = user->GetVideoPipe();
pipe->subscribe(ZoomVideoSDKResolution_720P, videoCapture);
```
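
To keep a frame after the callback returns, copy the three planes out and apply any rotation to the copy. The minimal sketch below assumes tightly packed planes (row stride equals plane width), which you should confirm for your SDK version. `I420Frame`, `CopyI420`, `RotatePlane90`, and `Rotate90` are hypothetical helpers, not SDK API.

```cpp
#include <cassert>
#include <cstddef>
#include <cstdint>
#include <vector>

// Hypothetical owning container for one I420 frame
struct I420Frame {
    std::size_t width = 0;
    std::size_t height = 0;
    std::vector<std::uint8_t> y, u, v;
};

// Assumption: planes are tightly packed (no row padding)
I420Frame CopyI420(const char* y, const char* u, const char* v,
                   std::size_t width, std::size_t height) {
    assert(y && u && v);
    const std::size_t lumaSize = width * height;
    // U and V are subsampled 2x in each direction, rounded up for odd sizes
    const std::size_t chromaSize = ((width + 1) / 2) * ((height + 1) / 2);

    I420Frame frame;
    frame.width = width;
    frame.height = height;
    frame.y.assign(y, y + lumaSize);
    frame.u.assign(u, u + chromaSize);
    frame.v.assign(v, v + chromaSize);
    return frame;
}

// Rotates one w x h plane 90 degrees clockwise; the result is h x w
std::vector<std::uint8_t> RotatePlane90(const std::vector<std::uint8_t>& src,
                                        std::size_t w, std::size_t h) {
    std::vector<std::uint8_t> dst(src.size());
    for (std::size_t row = 0; row < h; ++row) {
        for (std::size_t col = 0; col < w; ++col) {
            dst[col * h + (h - 1 - row)] = src[row * w + col];
        }
    }
    return dst;
}

// Rotates all three planes and swaps width and height
I420Frame Rotate90(const I420Frame& in) {
    const std::size_t cw = (in.width + 1) / 2;
    const std::size_t ch = (in.height + 1) / 2;
    I420Frame out;
    out.width = in.height;
    out.height = in.width;
    out.y = RotatePlane90(in.y, in.width, in.height);
    out.u = RotatePlane90(in.u, cw, ch);
    out.v = RotatePlane90(in.v, cw, ch);
    return out;
}
```

Under these assumptions a 1280x720 frame is 921,600 bytes of Y plus 230,400 bytes each of U and V, or 1,382,400 bytes in total.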

### 3. Audio Capture: VSDK_getRawAudio

Capture raw PCM audio. Demonstrates:
- Mixed audio (all participants)
- Per-user audio separation
- Audio format (sample rate, channels)

**Key patterns:**
```cpp
void onMixedAudioRawDataReceived(AudioRawData* data) override {
    char* buffer = data->GetBuffer();
    int length = data->GetBufferLen();
    int sampleRate = data->GetSampleRate();  // 32000 Hz
    int channels = data->GetChannelNum();     // 1 or 2
    // Process PCM audio...
}
```
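
Raw PCM carries no format information, so a dump needs the sample rate and channel count stored alongside it to be playable. A minimal sketch, assuming 16-bit signed little-endian interleaved samples (an assumption, verify against your SDK version). `PcmDurationMs` and `MakeWavHeader` are hypothetical helpers.

```cpp
#include <cassert>
#include <cstdint>
#include <vector>

// Assumption: 16-bit PCM, so 2 bytes per sample per channel
constexpr std::uint32_t kBytesPerSample = 2;

// Playback duration of a PCM buffer, in milliseconds
double PcmDurationMs(std::uint32_t bytes, std::uint32_t sampleRate,
                     std::uint32_t channels) {
    assert(sampleRate > 0 && channels > 0);
    const std::uint32_t frames = bytes / (kBytesPerSample * channels);
    return 1000.0 * frames / sampleRate;
}

// Builds the canonical 44-byte WAV header for dataBytes of PCM
std::vector<std::uint8_t> MakeWavHeader(std::uint32_t dataBytes,
                                        std::uint32_t sampleRate,
                                        std::uint32_t channels) {
    std::vector<std::uint8_t> h;
    auto tag = [&h](const char* s) { h.insert(h.end(), s, s + 4); };
    auto le = [&h](std::uint32_t value, int bytes) {  // Little-endian write
        for (int i = 0; i < bytes; ++i) {
            h.push_back(static_cast<std::uint8_t>((value >> (8 * i)) & 0xFF));
        }
    };
    const std::uint32_t blockAlign = channels * kBytesPerSample;

    tag("RIFF");
    le(36 + dataBytes, 4);           // File size minus the first 8 bytes
    tag("WAVE");
    tag("fmt ");
    le(16, 4);                       // fmt chunk size
    le(1, 2);                        // Format 1 = integer PCM
    le(channels, 2);
    le(sampleRate, 4);
    le(sampleRate * blockAlign, 4);  // Bytes per second
    le(blockAlign, 2);
    le(kBytesPerSample * 8, 2);      // Bits per sample
    tag("data");
    le(dataBytes, 4);
    return h;
}
```

For example, 640 bytes of mono audio at 32000 Hz is 320 samples, or 10 ms. Because the header contains the total data size, write it (or rewrite it) once capture has finished.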

### 4. Video Injection: VSDK_sendRawVideo

Send custom video through a virtual camera. Demonstrates:
- `IZoomVideoSDKVideoSource` implementation
- Frame sending with `sendVideoFrame()`
- YUV frame creation
- Frame rate control
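
Frame creation and frame rate control can be sketched without the SDK. This assumes one contiguous buffer laid out as Y, then U, then V. `MakeGrayI420`, `SendFrames`, and the `send` callback are hypothetical; `send` stands in for your call to `sendVideoFrame()`, whose exact parameters you should take from the SDK header.

```cpp
#include <cassert>
#include <chrono>
#include <cstddef>
#include <functional>
#include <thread>
#include <vector>

// Builds a solid gray I420 frame: Y = luma, U = V = 128 (no color)
std::vector<char> MakeGrayI420(int width, int height, unsigned char luma) {
    const std::size_t lumaSize = static_cast<std::size_t>(width) * height;
    const std::size_t chromaSize =
        static_cast<std::size_t>((width + 1) / 2) * ((height + 1) / 2);
    std::vector<char> frame(lumaSize, static_cast<char>(luma));
    frame.insert(frame.end(), 2 * chromaSize, static_cast<char>(128));
    return frame;
}

// Hypothetical stand-in for sendVideoFrame(): buffer, width, height, length
using SendFn = std::function<void(char*, int, int, int)>;

// Sends frameCount frames at roughly fps frames per second
void SendFrames(int width, int height, int fps, int frameCount,
                const SendFn& send) {
    assert(fps > 0);
    const auto interval = std::chrono::microseconds(1000000 / fps);
    auto deadline = std::chrono::steady_clock::now();

    for (int i = 0; i < frameCount; ++i) {
        // Vary brightness within the video range 16..235 so frames differ
        const auto luma = static_cast<unsigned char>(16 + i % 220);
        std::vector<char> frame = MakeGrayI420(width, height, luma);
        send(frame.data(), width, height, static_cast<int>(frame.size()));

        deadline += interval;
        std::this_thread::sleep_until(deadline);
    }
}
```

Sleeping until an absolute deadline, instead of for a fixed duration, keeps the time spent building and sending each frame from accumulating as drift. Run the loop on a worker thread so it does not block the message loop.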

### 5. Audio Injection: VSDK_sendRawAudio

Send custom audio through a virtual microphone. Demonstrates:
- `IZoomVideoSDKVirtualAudioMic` implementation
- PCM audio sending
- Sample rate matching
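
If the source audio's sample rate differs from the rate you report when sending, playback speed and pitch will be wrong. A minimal sketch of matching the rate with linear interpolation and then splitting the result into small chunks, assuming mono 16-bit samples. The 10 ms chunk size and the helpers `ResampleLinear` and `SplitInto10ms` are assumptions for illustration, not necessarily what the sample does.

```cpp
#include <algorithm>
#include <cassert>
#include <cmath>
#include <cstddef>
#include <cstdint>
#include <vector>

// Linear-interpolation resampler for mono 16-bit PCM (no anti-alias filter)
std::vector<std::int16_t> ResampleLinear(const std::vector<std::int16_t>& in,
                                         std::uint32_t inRate,
                                         std::uint32_t outRate) {
    assert(inRate > 0 && outRate > 0);
    if (in.empty()) return {};

    const std::size_t outLen = static_cast<std::size_t>(
        static_cast<std::uint64_t>(in.size()) * outRate / inRate);
    std::vector<std::int16_t> out(outLen);
    for (std::size_t i = 0; i < outLen; ++i) {
        // Fractional position of output sample i on the input timeline
        const double pos = static_cast<double>(i) * inRate / outRate;
        const std::size_t k = static_cast<std::size_t>(pos);
        const std::size_t next = std::min(k + 1, in.size() - 1);
        const double frac = pos - static_cast<double>(k);
        out[i] = static_cast<std::int16_t>(
            std::lround(in[k] + (in[next] - in[k]) * frac));
    }
    return out;
}

// Assumption: 10 ms chunks; the last chunk may be shorter
std::vector<std::vector<std::int16_t>> SplitInto10ms(
    const std::vector<std::int16_t>& pcm, std::uint32_t sampleRate) {
    const std::size_t chunk = sampleRate / 100;
    assert(chunk > 0);
    std::vector<std::vector<std::int16_t>> chunks;
    for (std::size_t start = 0; start < pcm.size(); start += chunk) {
        const std::size_t end = std::min(start + chunk, pcm.size());
        chunks.emplace_back(pcm.begin() + start, pcm.begin() + end);
    }
    return chunks;
}
```

Linear interpolation is adequate for testing. When downsampling production audio, use a resampler with a low-pass filter to avoid aliasing.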

---

## Sample Categories

### Raw Data Capture

| Sample | Input | Output |
|--------|-------|--------|
| VSDK_getRawVideo | Remote video | YUV420 frames |
| VSDK_getRawAudio | Session audio | PCM samples |
| VSDK_getRawShare | Screen share | YUV420 frames |

### Raw Data Injection

| Sample | Input | Output |
|--------|-------|--------|
| VSDK_sendRawVideo | YUV420 frames | Virtual camera |
| VSDK_sendRawAudio | PCM samples | Virtual mic |
| VSDK_sendRawShare | YUV420 frames | Screen share |

### Communication

| Sample | Feature |
|--------|---------|
| VSDK_CommandChannel | Custom command messaging (limit: 60 messages/sec) |
| VSDK_CallIn | PSTN phone dial-in |
| VSDK_Callout | PSTN phone dial-out |
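
One way to stay under the command channel's 60 messages per second is a client-side check before each send. A minimal sketch using a sliding one-second window; `CommandRateLimiter` is a hypothetical helper, and the window model is an assumption about how to approximate the limit.

```cpp
#include <cassert>
#include <chrono>
#include <cstddef>
#include <deque>

// Hypothetical sliding-window limiter; not thread-safe
class CommandRateLimiter {
public:
    using Clock = std::chrono::steady_clock;

    explicit CommandRateLimiter(std::size_t perSecond = 60) : limit_(perSecond) {
        assert(limit_ > 0);
    }

    // Returns true and records the send if the last second has room for it
    bool TryAcquire(Clock::time_point now = Clock::now()) {
        while (!sent_.empty() && now - sent_.front() >= std::chrono::seconds(1)) {
            sent_.pop_front();  // Drop sends that have left the window
        }
        if (sent_.size() >= limit_) return false;
        sent_.push_back(now);
        return true;
    }

private:
    std::size_t limit_;
    std::deque<Clock::time_point> sent_;
};
```

Call `TryAcquire()` before each send, and queue or drop the command when it returns `false`.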

### Recording & Streaming

| Sample | Feature |
|--------|---------|
| VSDK_CloudRecording | Zoom cloud recording |
| VSDK_RTMSDemo | Real-time messaging service |

### Advanced Features

| Sample | Feature |
|--------|---------|
| VSDK_ServiceQuality | Network quality statistics |
| VSDK_TranscriptionAndTranslation | Live captions |
| VSDK_MultiStreamVideo | Multiple video streams |
| VSDK_PreviewCameraAndMicrophone | Device preview before join |
| VSDK_ShareScreenPreprocessorDemo | Custom share processing |

---

## Common Patterns Across Samples

### 1. Initialization Pattern

All samples follow this pattern:
```cpp
// Initialize SDK
IZoomVideoSDK* sdk = CreateZoomVideoSDKObj();
ZoomVideoSDKInitParams params;
params.domain = L"https://zoom.us";
params.videoRawDataMemoryMode = ZoomVideoSDKRawDataMemoryModeHeap;
sdk->initialize(params);
```

### 2. Delegate Registration

Always register the delegate before joining, so early callbacks such as `onSessionJoin()` are not missed:
```cpp
sdk->addListener(new MyDelegate());
sdk->joinSession(context);
```
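
The delegate has to outlive its registration, and it should be unregistered before it is destroyed. A minimal RAII sketch, assuming the SDK object pairs `addListener()` with `removeListener()` and does not take ownership of the pointer. `ScopedListener`, `FakeSdk`, and `FakeDelegate` are hypothetical; the fakes exist only so the sketch compiles without the SDK.

```cpp
#include <algorithm>
#include <cassert>
#include <vector>

// Registers on construction, unregisters on destruction
template <typename Sdk, typename Listener>
class ScopedListener {
public:
    ScopedListener(Sdk* sdk, Listener* listener) : sdk_(sdk), listener_(listener) {
        assert(sdk_ && listener_);
        sdk_->addListener(listener_);
    }
    ~ScopedListener() { sdk_->removeListener(listener_); }

    // Copying would unregister the same listener twice
    ScopedListener(const ScopedListener&) = delete;
    ScopedListener& operator=(const ScopedListener&) = delete;

private:
    Sdk* sdk_;
    Listener* listener_;
};

// Hypothetical stand-ins for the SDK object and your delegate
struct FakeDelegate {};
struct FakeSdk {
    std::vector<FakeDelegate*> listeners;
    void addListener(FakeDelegate* d) { listeners.push_back(d); }
    void removeListener(FakeDelegate* d) {
        listeners.erase(std::remove(listeners.begin(), listeners.end(), d),
                        listeners.end());
    }
};
```

Declare the delegate first and the guard second. C++ destroys locals in reverse order, so the listener is removed before the delegate goes away.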

### 3. Audio Connection

Connect audio in the `onSessionJoin()` callback, not as part of the join request:
```cpp
// Before joinSession(): disable automatic audio connection
context.audioOption.connect = false;

// In your delegate class: connect once the join has completed
void onSessionJoin() override {
    sdk->getAudioHelper()->startAudio();
}
```

### 4. Message Loop

All samples run a Windows message loop, which SDK callbacks depend on:
```cpp
std::atomic<bool> g_exit{false};  // Requires <atomic>; set to true to stop the loop

while (!g_exit) {
    MSG msg;
    while (PeekMessage(&msg, NULL, 0, 0, PM_REMOVE)) {
        TranslateMessage(&msg);
        DispatchMessage(&msg);
    }
    Sleep(10);
}
```
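
The loop matters because queued work runs only when something drains the queue. The portable sketch below models that behavior; it is a simplified analogy, not the SDK's internals, and `MessagePump` is a hypothetical name. `PumpPending()` mirrors the inner `PeekMessage` loop and `Run()` mirrors the outer one.

```cpp
#include <atomic>
#include <cassert>
#include <chrono>
#include <deque>
#include <functional>
#include <mutex>
#include <thread>
#include <utility>

// Hypothetical model of a thread's message queue
class MessagePump {
public:
    // Safe to call from any thread; only queues the callback
    void Post(std::function<void()> callback) {
        assert(callback != nullptr);
        std::lock_guard<std::mutex> lock(mutex_);
        queue_.push_back(std::move(callback));
    }

    // Runs queued callbacks until the queue is empty; returns how many ran
    int PumpPending() {
        int handled = 0;
        for (;;) {
            std::function<void()> next;
            {
                std::lock_guard<std::mutex> lock(mutex_);
                if (queue_.empty()) return handled;
                next = std::move(queue_.front());
                queue_.pop_front();
            }
            next();  // Called without the lock, so it may Post() again
            ++handled;
        }
    }

    // Pumps until exitFlag is set, sleeping 10 ms between passes
    void Run(const std::atomic<bool>& exitFlag) {
        while (!exitFlag) {
            PumpPending();
            std::this_thread::sleep_for(std::chrono::milliseconds(10));
        }
    }

private:
    std::mutex mutex_;
    std::deque<std::function<void()>> queue_;
};
```

In this model, a thread that blocks instead of pumping never sees its callbacks, and a slow callback delays every callback queued behind it.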

---

## Building Samples

### Prerequisites

1. Visual Studio 2019 or 2022
2. Windows SDK 10.0.19041.0+
3. Zoom Video SDK for Windows (download from the Zoom App Marketplace)

### Build Steps

1. Open the sample's solution file (`.sln`) in Visual Studio
2. Set the platform to x64
3. Set the configuration to Release
4. Build the solution (Ctrl+Shift+B)
5. Copy the SDK DLLs to the output directory, next to the built executable

### Configuration

Each sample reads its session settings from `config.json`:
```json
{
  "jwt": "your-jwt-token",
  "session_name": "test-session",
  "password": "",
  "user_name": "Bot"
}
```
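
JSON values are normally UTF-8, while the session context on Windows takes wide strings (`L"..."`). A minimal sketch of the conversion, assuming the values have already been parsed and are well-formed UTF-8. `Utf8ToWide`, `SessionConfig`, and `MakeSessionConfig` are hypothetical; on Windows, `MultiByteToWideChar` with `CP_UTF8` does the same job with full validation available.

```cpp
#include <cassert>
#include <cstddef>
#include <cstdint>
#include <string>

// Assumption: input is well-formed UTF-8
std::wstring Utf8ToWide(const std::string& in) {
    std::wstring out;
    for (std::size_t i = 0; i < in.size();) {
        const auto lead = static_cast<unsigned char>(in[i]);
        // Number of continuation bytes, derived from the lead byte
        const std::size_t extra =
            lead < 0x80 ? 0 : lead < 0xE0 ? 1 : lead < 0xF0 ? 2 : 3;
        assert(i + extra < in.size());

        std::uint32_t cp = extra == 0 ? lead : (lead & (0x3Fu >> extra));
        for (std::size_t k = 1; k <= extra; ++k) {
            cp = (cp << 6) | (static_cast<unsigned char>(in[i + k]) & 0x3Fu);
        }
        i += extra + 1;

        if (sizeof(wchar_t) == 2 && cp > 0xFFFF) {
            // Windows wchar_t is UTF-16: emit a surrogate pair
            cp -= 0x10000;
            out.push_back(static_cast<wchar_t>(0xD800 + (cp >> 10)));
            out.push_back(static_cast<wchar_t>(0xDC00 + (cp & 0x3FF)));
        } else {
            out.push_back(static_cast<wchar_t>(cp));
        }
    }
    return out;
}

// Hypothetical owner for the converted config.json values
struct SessionConfig {
    std::wstring jwt, sessionName, password, userName;
};

SessionConfig MakeSessionConfig(const std::string& jwt, const std::string& session,
                                const std::string& password, const std::string& user) {
    return {Utf8ToWide(jwt), Utf8ToWide(session), Utf8ToWide(password),
            Utf8ToWide(user)};
}
```

Keep the `SessionConfig` alive at least until `joinSession()` returns. An assignment such as `ctx.token = cfg.jwt.c_str()` stores a pointer, so calling `c_str()` on a temporary string leaves it dangling.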

---

## Related Documentation

- [SDK Architecture Pattern](../concepts/sdk-architecture-pattern.md) - Universal patterns
- [Session Join Pattern](../examples/session-join-pattern.md) - Complete join code
- [Raw Video Capture](../examples/raw-video-capture.md) - YUV capture details
- [API Reference](windows-reference.md) - Method signatures
- [Delegate Methods](delegate-methods.md) - All callbacks

---

## External Resources

- **GitHub Repository**: https://github.com/zoom/videosdk-windows-rawdata-sample
- **Official Documentation**: https://developers.zoom.us/docs/video-sdk/windows/
- **API Reference**: https://marketplacefront.zoom.us/sdk/custom/windows/
- **Developer Forum**: https://devforum.zoom.us/

---

**Recommendation**: Start with `VSDK_SkeletonDemo` to understand the basic flow, then move to `VSDK_getRawVideo` (video frames) or `VSDK_getRawAudio` (PCM audio), depending on which media you need.
