# Zoom Video SDK Windows - API Reference

**Source**: https://marketplacefront.zoom.us/sdk/custom/windows/

---

## API Hierarchy (5 Levels Deep)

The SDK exposes its objects in five levels below a singleton entry point. Start from `IZoomVideoSDK` and follow each method's return type to reach the next object.

### Level 1: Entry Point (Singleton)

```
CreateZoomVideoSDKObj() → IZoomVideoSDK*
```

| Method | Returns | Purpose |
|--------|---------|---------|
| `initialize(params)` | `ZoomVideoSDKErrors` | Initialize SDK (call once) |
| `joinSession(context)` | `IZoomVideoSDKSession*` | Join and get session object |
| `leaveSession(end)` | `ZoomVideoSDKErrors` | Leave or end session |
| `addListener(delegate)` | `void` | Register event callbacks |
| `getSessionInfo()` | `IZoomVideoSDKSession*` | Get current session |
| `getVideoHelper()` | `IZoomVideoSDKVideoHelper*` | Camera/video control |
| `getAudioHelper()` | `IZoomVideoSDKAudioHelper*` | Mic/speaker control |
| `getShareHelper()` | `IZoomVideoSDKShareHelper*` | Screen sharing |
| `getChatHelper()` | `IZoomVideoSDKChatHelper*` | Chat messaging |
| `getUserHelper()` | `IZoomVideoSDKUserHelper*` | User management |
| `getRecordingHelper()` | `IZoomVideoSDKRecordingHelper*` | Cloud recording |
| `getCmdChannel()` | `IZoomVideoSDKCmdChannel*` | Custom signaling |
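
The table lists the entry-point methods but not an order for calling them. A minimal sketch of one plausible startup sequence follows, assuming the listener should be registered before joining so early session events are not missed. `FakeSdk`, `startSession`, and the empty structs are hypothetical stand-ins that let the code compile without the SDK headers.

```cpp
#include <cassert>
#include <string>
#include <vector>

// Hypothetical stand-ins for the SDK types (not the real declarations).
enum Errors { Errors_Success = 0, Errors_Internal = 2 };
struct InitParams {};
struct SessionContext {};
struct Session {};
struct Delegate {};

// Hypothetical SDK double that records which methods were called.
struct FakeSdk {
    std::vector<std::string> calls;
    Errors initResult = Errors_Success;
    Session session;

    Errors initialize(InitParams&) { calls.push_back("initialize"); return initResult; }
    void addListener(Delegate*) { calls.push_back("addListener"); }
    Session* joinSession(SessionContext&) { calls.push_back("joinSession"); return &session; }
};

// Hypothetical helper: initialize, register callbacks, then join.
// Returns nullptr without joining if initialization fails.
Session* startSession(FakeSdk* sdk, InitParams& init, SessionContext& ctx, Delegate* listener) {
    assert(sdk != nullptr);
    if (sdk->initialize(init) != Errors_Success) return nullptr;
    sdk->addListener(listener);  // Assumption: register before joining
    return sdk->joinSession(ctx);
}
```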

### Level 2: Core Helpers & Session

#### IZoomVideoSDKSession
```cpp
IZoomVideoSDKSession* session = sdk->getSessionInfo();
```

| Method | Returns | Purpose |
|--------|---------|---------|
| `getMyself()` | `IZoomVideoSDKUser*` | Current user object |
| `getRemoteUsers()` | `IVideoSDKVector<IZoomVideoSDKUser*>*` | All remote users |
| `getSessionName()` | `const zchar_t*` | Session name |
| `getSessionID()` | `const zchar_t*` | Unique session ID |
| `getSessionPassword()` | `const zchar_t*` | Session password |
| `getSessionHost()` | `IZoomVideoSDKUser*` | Host user |

#### IZoomVideoSDKVideoHelper
Controls YOUR camera only. It does NOT control remote users' video; to display that, use the remote user's canvas or raw data pipe (Level 3).

| Method | Returns | Purpose |
|--------|---------|---------|
| `startVideo()` | `ZoomVideoSDKErrors` | Turn on your camera |
| `stopVideo()` | `ZoomVideoSDKErrors` | Turn off your camera |
| `rotateMyVideo(rotation)` | `bool` | Rotate camera output |
| `switchCamera(deviceId)` | `bool` | Change camera device |
| `getCameraList()` | `IVideoSDKVector<IZoomVideoSDKCameraDevice*>*` | Available cameras |
| `getNumberOfCameras()` | `uint32_t` | Camera count |
| `startVideoCanvasPreview(hwnd, aspect, resolution)` | `ZoomVideoSDKErrors` | Preview your video |
| `stopVideoCanvasPreview(hwnd)` | `ZoomVideoSDKErrors` | Stop preview |

#### IZoomVideoSDKAudioHelper
| Method | Returns | Purpose |
|--------|---------|---------|
| `startAudio()` | `ZoomVideoSDKErrors` | Connect to audio |
| `stopAudio()` | `ZoomVideoSDKErrors` | Disconnect audio |
| `muteAudio(user)` | `ZoomVideoSDKErrors` | Mute a user |
| `unmuteAudio(user)` | `ZoomVideoSDKErrors` | Unmute a user |
| `getMicList()` | `IVideoSDKVector<IZoomVideoSDKMicDevice*>*` | Available mics |
| `getSpeakerList()` | `IVideoSDKVector<IZoomVideoSDKSpeakerDevice*>*` | Available speakers |
| `selectMic(deviceId, name)` | `ZoomVideoSDKErrors` | Select mic |
| `selectSpeaker(deviceId, name)` | `ZoomVideoSDKErrors` | Select speaker |

#### IZoomVideoSDKShareHelper
| Method | Returns | Purpose |
|--------|---------|---------|
| `startShareScreen(monitorId)` | `ZoomVideoSDKErrors` | Share a monitor |
| `startShareWindow(hwnd)` | `ZoomVideoSDKErrors` | Share a window |
| `stopShare()` | `ZoomVideoSDKErrors` | Stop sharing |
| `isShareLocked()` | `bool` | Check if locked |
| `lockShare(lock)` | `ZoomVideoSDKErrors` | Lock sharing |
| `isOtherSharing()` | `bool` | Check if another user is sharing |

### Level 3: User & Rendering Objects

#### IZoomVideoSDKUser
Represents a participant. Get from `session->getMyself()` or callbacks.

| Method | Returns | Purpose |
|--------|---------|---------|
| `getUserID()` | `const zchar_t*` | Unique user ID |
| `getUserName()` | `const zchar_t*` | Display name |
| `isHost()` | `bool` | Is session host? |
| `isManager()` | `bool` | Is manager? |
| `GetVideoCanvas()` | `IZoomVideoSDKCanvas*` | **SDK-rendered video** |
| `GetVideoPipe()` | `IZoomVideoSDKRawDataPipe*` | **Raw YUV frames** |
| `GetShareCanvas()` | `IZoomVideoSDKCanvas*` | SDK-rendered share |
| `GetSharePipe()` | `IZoomVideoSDKRawDataPipe*` | Raw share frames |
| `getVideoStatus()` | `ZoomVideoSDKVideoStatus` | Video on/off state |
| `getAudioStatus()` | `ZoomVideoSDKAudioStatus` | Audio mute state |

#### IZoomVideoSDKCanvas (SDK Rendering)
Let the SDK render video directly to your HWND. **Recommended for most apps.**

| Method | Returns | Purpose |
|--------|---------|---------|
| `subscribeWithView(hwnd, aspect, resolution)` | `ZoomVideoSDKErrors` | Start rendering to HWND |
| `unSubscribeWithView(hwnd)` | `ZoomVideoSDKErrors` | Stop rendering |
| `setAspectMode(aspect)` | `ZoomVideoSDKErrors` | Change aspect ratio |
| `setResolution(resolution)` | `ZoomVideoSDKErrors` | Change resolution |

#### IZoomVideoSDKRawDataPipe (Raw YUV Access)
Get raw YUV420 frames for custom processing.

| Method | Returns | Purpose |
|--------|---------|---------|
| `subscribe(resolution, delegate)` | `ZoomVideoSDKErrors` | Start receiving frames |
| `unSubscribe(delegate)` | `ZoomVideoSDKErrors` | Stop receiving |
| `getVideoStatus()` | `ZoomVideoSDKVideoStatus` | Check if video is on |

#### IZoomVideoSDKShareAction
Received in `onUserShareStatusChanged` callback. Controls remote share subscription.

| Method | Returns | Purpose |
|--------|---------|---------|
| `subscribe()` | `ZoomVideoSDKErrors` | Subscribe to share |
| `unSubscribe()` | `ZoomVideoSDKErrors` | Unsubscribe |
| `subscribeWithView(hwnd, aspect)` | `ZoomVideoSDKErrors` | Render share to HWND |
| `unSubscribeWithView(hwnd)` | `ZoomVideoSDKErrors` | Stop rendering |
| `getShareCanvas()` | `IZoomVideoSDKCanvas*` | Get share canvas |
| `getSharePipe()` | `IZoomVideoSDKRawDataPipe*` | Get raw share pipe |
| `getShareType()` | `ZoomVideoSDKShareType` | Screen/window/etc |

### Level 4: Devices, Chat & Callbacks

#### IZoomVideoSDKCameraDevice
| Method | Returns |
|--------|---------|
| `getDeviceId()` | `const zchar_t*` |
| `getDeviceName()` | `const zchar_t*` |
| `isSelectedDevice()` | `bool` |

#### IZoomVideoSDKMicDevice / IZoomVideoSDKSpeakerDevice
| Method | Returns |
|--------|---------|
| `getDeviceId()` | `const zchar_t*` |
| `getDeviceName()` | `const zchar_t*` |
| `isSelectedDevice()` | `bool` |
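
Camera, mic, and speaker devices share `isSelectedDevice()`, so one template can look up the active entry in any of the device lists. This is a minimal sketch that relies only on `GetCount()`, `GetItem()`, and `isSelectedDevice()`; `findSelectedDevice`, `FakeDevice`, and `FakeVector` are hypothetical names added for illustration.

```cpp
#include <cassert>
#include <vector>

// Hypothetical helper: returns the first selected device, or nullptr if none.
template <typename List>
auto findSelectedDevice(List* list) -> decltype(list->GetItem(0)) {
    if (!list) return nullptr;  // Defensive: treat a missing list as empty
    for (int i = 0; i < list->GetCount(); i++) {
        auto device = list->GetItem(i);
        if (device && device->isSelectedDevice()) return device;
    }
    return nullptr;
}

// Hypothetical stand-ins for a device and for IVideoSDKVector.
struct FakeDevice {
    const wchar_t* id;
    bool selected;
    const wchar_t* getDeviceId() { return id; }
    bool isSelectedDevice() { return selected; }
};

template <typename T>
struct FakeVector {
    std::vector<T> items;
    int GetCount() { return static_cast<int>(items.size()); }
    T GetItem(int index) {
        assert(index >= 0 && index < GetCount());
        return items[index];
    }
};
```

With the real SDK, a call such as `findSelectedDevice(sdk->getAudioHelper()->getMicList())` should fit the same template.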

#### IZoomVideoSDKChatHelper
| Method | Returns | Purpose |
|--------|---------|---------|
| `sendChatToAll(message)` | `ZoomVideoSDKErrors` | Broadcast message |
| `sendChatToUser(user, message)` | `ZoomVideoSDKErrors` | Private message |
| `canChatMessageBeDeleted(msgId)` | `bool` | Check delete permission |
| `deleteChatMessage(msgId)` | `ZoomVideoSDKErrors` | Delete a message |

#### IZoomVideoSDKChatMessage
Received in `onChatNewMessageNotify` callback.

| Method | Returns |
|--------|---------|
| `getMessageID()` | `const zchar_t*` |
| `getSendUser()` | `IZoomVideoSDKUser*` |
| `getReceiverUser()` | `IZoomVideoSDKUser*` |
| `getContent()` | `const zchar_t*` |
| `getTimeStamp()` | `time_t` |
| `isChatToAll()` | `bool` |
| `isSelfSend()` | `bool` |
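
These getters are enough to build a display line inside `onChatNewMessageNotify`. The sketch below assumes `zchar_t` is `wchar_t` and that the user and content pointers may be null; `formatChatLine`, `FakeUser`, `FakeChatMessage`, and the label text are hypothetical.

```cpp
#include <cassert>
#include <string>

// Hypothetical helper: display name, or a fallback for a null user or name.
template <typename User>
std::wstring nameOf(User* user) {
    const wchar_t* name = user ? user->getUserName() : nullptr;
    return name ? name : L"Unknown";
}

// Hypothetical helper: builds "<sender> (to <target>): <content>".
template <typename Message>
std::wstring formatChatLine(Message* msg) {
    assert(msg != nullptr);
    std::wstring sender = msg->isSelfSend() ? L"Me" : nameOf(msg->getSendUser());
    std::wstring target = msg->isChatToAll() ? L"all" : nameOf(msg->getReceiverUser());
    const wchar_t* content = msg->getContent();
    return sender + L" (to " + target + L"): " + (content ? content : L"");
}

// Hypothetical stand-ins for IZoomVideoSDKUser and IZoomVideoSDKChatMessage.
struct FakeUser {
    const wchar_t* name;
    const wchar_t* getUserName() { return name; }
};

struct FakeChatMessage {
    FakeUser* sender;
    FakeUser* receiver;
    const wchar_t* content;
    bool toAll;
    bool self;
    FakeUser* getSendUser() { return sender; }
    FakeUser* getReceiverUser() { return receiver; }
    const wchar_t* getContent() { return content; }
    bool isChatToAll() { return toAll; }
    bool isSelfSend() { return self; }
};
```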

#### IZoomVideoSDKRawDataPipeDelegate
Implement this to receive raw YUV frames.

```cpp
class MyVideoRenderer : public IZoomVideoSDKRawDataPipeDelegate {
public:
    void onRawDataFrameReceived(YUVRawDataI420* data) override {
        // Called for each frame: process or copy it here
    }
    void onRawDataStatusChanged(RawDataStatus status) override {
        // Called when the raw data stream turns on or off
    }
};
```

### Level 5: Raw Data & Utilities

#### YUVRawDataI420
Video frame in YUV420 format (I420).

| Method | Returns | Purpose |
|--------|---------|---------|
| `GetYBuffer()` | `char*` | Y plane (luminance) |
| `GetUBuffer()` | `char*` | U plane (chrominance) |
| `GetVBuffer()` | `char*` | V plane (chrominance) |
| `GetStreamWidth()` | `unsigned int` | Frame width |
| `GetStreamHeight()` | `unsigned int` | Frame height |
| `GetRotation()` | `unsigned int` | 0, 90, 180, 270 |
| `GetTimeStamp()` | `unsigned long long` | Frame timestamp |
| `CanAddRef()` / `AddRef()` / `Release()` | `bool` / `bool` / `int` | Reference counting |
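
To use a frame after the callback returns, you can either hold a reference or copy the planes. A minimal sketch of both options follows, with tightly packed planes (no row padding) and a check of the `bool` that `AddRef()` returns. `retainFrame`, `copyFrame`, `I420Copy`, and `FakeFrame` are hypothetical.

```cpp
#include <cassert>
#include <cstddef>
#include <memory>
#include <vector>

// Hypothetical helper: holds a reference and calls Release() when the last
// shared_ptr is destroyed. Returns nullptr if the frame cannot be retained.
template <typename Frame>
std::shared_ptr<Frame> retainFrame(Frame* frame) {
    if (!frame || !frame->CanAddRef() || !frame->AddRef()) return nullptr;
    return std::shared_ptr<Frame>(frame, [](Frame* f) { f->Release(); });
}

// Hypothetical owned copy of the three planes.
struct I420Copy {
    unsigned int width = 0, height = 0;
    std::vector<char> y, u, v;
};

template <typename Frame>
I420Copy copyFrame(Frame* frame) {
    assert(frame != nullptr);
    I420Copy out;
    out.width = frame->GetStreamWidth();
    out.height = frame->GetStreamHeight();
    // I420: full-size Y plane; U and V are subsampled 2x in each direction.
    // Planes are tightly packed.
    const std::size_t ySize = static_cast<std::size_t>(out.width) * out.height;
    const std::size_t cSize =
        static_cast<std::size_t>(out.width / 2) * (out.height / 2);
    out.y.assign(frame->GetYBuffer(), frame->GetYBuffer() + ySize);
    out.u.assign(frame->GetUBuffer(), frame->GetUBuffer() + cSize);
    out.v.assign(frame->GetVBuffer(), frame->GetVBuffer() + cSize);
    return out;
}

// Hypothetical stand-in for YUVRawDataI420: a 4x2 frame with a ref count.
struct FakeFrame {
    char y[8] = {}, u[2] = {}, v[2] = {};
    bool canAddRef = true;
    int refs = 1;
    char* GetYBuffer() { return y; }
    char* GetUBuffer() { return u; }
    char* GetVBuffer() { return v; }
    unsigned int GetStreamWidth() { return 4; }
    unsigned int GetStreamHeight() { return 2; }
    bool CanAddRef() { return canAddRef; }
    bool AddRef() { ++refs; return true; }
    int Release() { return --refs; }
};
```

Retaining avoids a copy; `copyFrame` is the fallback when `retainFrame` returns `nullptr`.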

#### AudioRawData
PCM audio samples (16-bit signed).

| Method | Returns | Purpose |
|--------|---------|---------|
| `GetBuffer()` | `char*` | PCM sample buffer |
| `GetBufferLen()` | `unsigned int` | Buffer size (bytes) |
| `GetSampleRate()` | `unsigned int` | Sample rate (Hz) |
| `GetChannelNum()` | `unsigned int` | 1=mono, 2=stereo |
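
`GetBufferLen()` counts bytes, not samples, so duration depends on both the sample rate and the channel count. A minimal sketch, assuming interleaved samples in native byte order; `pcmDurationMs` and `pcmPeak` are hypothetical helpers that take the values returned by the getters above.

```cpp
#include <algorithm>
#include <cassert>
#include <cstdint>
#include <cstdlib>
#include <cstring>

// Hypothetical helper: buffer duration in milliseconds.
// One sample frame = 2 bytes (16-bit) per channel.
double pcmDurationMs(unsigned int bufferLen, unsigned int sampleRate, unsigned int channels) {
    assert(sampleRate > 0 && channels > 0);
    const unsigned int frames = bufferLen / (2 * channels);
    return frames * 1000.0 / sampleRate;
}

// Hypothetical helper: largest absolute sample value across all channels (0..32768).
int pcmPeak(const char* buffer, unsigned int bufferLen) {
    int peak = 0;
    for (unsigned int i = 0; i + 1 < bufferLen; i += 2) {
        std::int16_t sample;
        std::memcpy(&sample, buffer + i, sizeof sample);  // Avoids unaligned reads
        peak = std::max(peak, std::abs(static_cast<int>(sample)));
    }
    return peak;
}
```

For example, 640 bytes of mono audio at 32000 Hz hold 320 samples, or 10 ms.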

#### IZoomVideoSDKUserHelper
Admin actions on users.

| Method | Returns | Purpose |
|--------|---------|---------|
| `removeUser(user)` | `bool` | Kick user from session |
| `makeHost(user)` | `bool` | Transfer host role |
| `makeManager(user)` | `bool` | Promote to manager |
| `revokeManager(user)` | `bool` | Demote manager |
| `changeName(user, name)` | `bool` | Rename user |

#### IZoomVideoSDKCmdChannel
Custom signaling (max 60 messages/second).

| Method | Returns | Purpose |
|--------|---------|---------|
| `sendCommand(user, command)` | `ZoomVideoSDKErrors` | Send to one user |
| `sendCommandToAll(command)` | `ZoomVideoSDKErrors` | Broadcast to all |
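
One way to stay under the 60 messages/second cap is to throttle on the client before sending. The sketch below uses a sliding one-second window, which is an assumption: how the SDK measures the limit is not specified here. `CommandRateLimiter` is a hypothetical class, and the caller supplies a monotonic timestamp in milliseconds.

```cpp
#include <cassert>
#include <cstddef>
#include <cstdint>
#include <deque>

// Hypothetical sliding-window limiter (not part of the SDK).
class CommandRateLimiter {
public:
    explicit CommandRateLimiter(std::size_t maxPerSecond = 60) : max_(maxPerSecond) {
        assert(max_ > 0);
    }

    // Returns true and records the send if fewer than max_ sends
    // happened in the last 1000 ms; otherwise returns false.
    bool tryAcquire(std::int64_t nowMs) {
        while (!sent_.empty() && nowMs - sent_.front() >= 1000) {
            sent_.pop_front();  // Drop timestamps that left the window
        }
        if (sent_.size() >= max_) return false;
        sent_.push_back(nowMs);
        return true;
    }

private:
    std::size_t max_;
    std::deque<std::int64_t> sent_;  // Send times, oldest first
};
```

Call `tryAcquire` before each send and queue the command for later when it returns `false`.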

#### IVirtualBackgroundItem
| Method | Returns |
|--------|---------|
| `getImageFilePath()` | `const zchar_t*` |
| `getImageName()` | `const zchar_t*` |
| `getType()` | `ZoomVideoSDKVirtualBackgroundDataType` |
| `isSelected()` | `bool` |

---

## Critical Timing Rules

### ⚠️ CRITICAL: Subscribe in onUserVideoStatusChanged, NOT onUserJoin

**WRONG** (causes Error 2 - Internal_Error):
```cpp
void onUserJoin(IZoomVideoSDKUserHelper* helper, IVideoSDKVector<IZoomVideoSDKUser*>* userList) {
    for (int i = 0; i < userList->GetCount(); i++) {
        IZoomVideoSDKUser* user = userList->GetItem(i);
        // ERROR: Video may not be ready yet!
        user->GetVideoCanvas()->subscribeWithView(hwnd, aspect, resolution);
    }
}
```

**CORRECT**:
```cpp
void onUserVideoStatusChanged(IZoomVideoSDKVideoHelper* helper, 
                               IVideoSDKVector<IZoomVideoSDKUser*>* userList) {
    IZoomVideoSDKUser* myself = sdk->getSessionInfo()->getMyself();
    
    for (int i = 0; i < userList->GetCount(); i++) {
        IZoomVideoSDKUser* user = userList->GetItem(i);
        if (user == myself) continue;  // Skip self
        
        // Check if video is actually on
        IZoomVideoSDKRawDataPipe* pipe = user->GetVideoPipe();
        if (pipe) {
            ZoomVideoSDKVideoStatus status = pipe->getVideoStatus();
            if (status.isOn) {
                // NOW it's safe to subscribe
                IZoomVideoSDKCanvas* canvas = user->GetVideoCanvas();
                canvas->subscribeWithView(hwnd, aspect, resolution);
            }
        }
    }
}
```

### Video Status Structure

```cpp
struct ZoomVideoSDKVideoStatus {
    bool isOn;      // true = video is transmitting
    bool hasSource; // true = camera is available
};
```

- `isOn == true` → Safe to subscribe
- `isOn == false` → Unsubscribe or skip
- `hasSource == false` → User has no camera
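
The rules above can be sketched as a small decision function. It assumes the app tracks whether it is already subscribed to each user, so repeated status callbacks do not trigger duplicate calls. `VideoStatus` mirrors the struct above; `VideoAction`, `decideVideoAction`, and `placeholderText` are hypothetical.

```cpp
#include <cassert>

// Local mirror of ZoomVideoSDKVideoStatus so the sketch is self-contained.
struct VideoStatus {
    bool isOn;
    bool hasSource;
};

// Hypothetical action enum.
enum class VideoAction { Subscribe, Unsubscribe, Skip };

// Act only when the desired state differs from the tracked state.
VideoAction decideVideoAction(const VideoStatus& status, bool alreadySubscribed) {
    if (status.isOn) {
        return alreadySubscribed ? VideoAction::Skip : VideoAction::Subscribe;
    }
    return alreadySubscribed ? VideoAction::Unsubscribe : VideoAction::Skip;
}

// Hypothetical tile text for a user whose video is off.
const char* placeholderText(const VideoStatus& status) {
    assert(!status.isOn);
    return status.hasSource ? "Camera off" : "No camera";
}
```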

### Subscribe Fail Reasons (onVideoCanvasSubscribeFail)

```cpp
enum ZoomVideoSDKSubscribeFailReason {
    ZoomVideoSDKSubscribeFailReason_None = 0,
    ZoomVideoSDKSubscribeFailReason_HasSubscribe1080POr720P = 1,
    ZoomVideoSDKSubscribeFailReason_HasSubscribeTwo720P = 2,
    ZoomVideoSDKSubscribeFailReason_HasSubscribeExceededLimit = 3,
    ZoomVideoSDKSubscribeFailReason_HasSubscribeTwoShare = 4,
    ZoomVideoSDKSubscribeFailReason_HasSubscribeVideo1080POr720PAndOneShare = 5,
    ZoomVideoSDKSubscribeFailReason_TooFrequentCall = 6
};
```

**Handling TooFrequentCall**: Space out subscribe calls, for example with `Sleep(200)` (200 ms) between them.
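
`Sleep` blocks the calling thread, including its message loop if it is the UI thread. As an alternative technique, the same 200 ms spacing could come from a queue drained by a periodic timer (for example, a `WM_TIMER` handler). This is a minimal sketch; `PacedQueue` is a hypothetical class and the caller supplies a monotonic timestamp in milliseconds.

```cpp
#include <cassert>
#include <cstdint>
#include <functional>
#include <queue>
#include <utility>

// Hypothetical non-blocking pacer (not part of the SDK). Single-threaded use only.
class PacedQueue {
public:
    explicit PacedQueue(std::int64_t gapMs = 200) : gapMs_(gapMs) { assert(gapMs_ >= 0); }

    // Queue a task, e.g. a lambda that calls subscribeWithView().
    void push(std::function<void()> task) { tasks_.push(std::move(task)); }

    // Runs at most one task, and only if gapMs_ has elapsed since the last one.
    // Returns true if a task ran.
    bool tick(std::int64_t nowMs) {
        if (tasks_.empty()) return false;
        if (hasRun_ && nowMs - lastRunMs_ < gapMs_) return false;
        std::function<void()> task = std::move(tasks_.front());
        tasks_.pop();
        hasRun_ = true;
        lastRunMs_ = nowMs;
        task();
        return true;
    }

private:
    std::int64_t gapMs_;
    std::int64_t lastRunMs_ = 0;
    bool hasRun_ = false;
    std::queue<std::function<void()>> tasks_;
};
```

A queued task runs later, so it should confirm the user is still in the session before touching the canvas.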

### SDK Error Codes Quick Reference

| Code | Name | Common Cause |
|------|------|--------------|
| 0 | Success | - |
| 1 | Wrong_Usage | Calling method in wrong state |
| 2 | Internal_Error | Video not ready, subscribe too early |
| 7 | Invalid_Parameter | NULL pointer, bad HWND |
| 8 | Call_Too_Frequently | Need Sleep() between calls |
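
For logging, the table can be turned into a lookup. The sketch below covers only the five codes listed; `errorName` and `mayRetryLater` are hypothetical helpers, and treating codes 2 and 8 as retryable is an assumption based on the causes above.

```cpp
#include <cassert>
#include <string>

// Hypothetical helper: names for the codes in the table only.
std::string errorName(int code) {
    switch (code) {
        case 0: return "Success";
        case 1: return "Wrong_Usage";
        case 2: return "Internal_Error";
        case 7: return "Invalid_Parameter";
        case 8: return "Call_Too_Frequently";
        default: return "Unlisted(" + std::to_string(code) + ")";
    }
}

// Assumption: timing-related failures may succeed later, while
// usage and parameter errors need a code fix instead of a retry.
bool mayRetryLater(int code) {
    assert(code != 0);  // Only meaningful for failures
    return code == 2 || code == 8;
}
```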

---

## Two Rendering Approaches

| Approach | Interface | When to Use |
|----------|-----------|-------------|
| **Canvas API** | `IZoomVideoSDKCanvas::subscribeWithView(hwnd, aspect, resolution)` | Standard apps, best quality |
| **Raw Data Pipe** | `IZoomVideoSDKRawDataPipe::subscribe(resolution, delegate)` | Custom processing, effects, recording |

### Canvas API (Recommended)
```cpp
// SDK renders directly to your window - no YUV conversion needed
IZoomVideoSDKCanvas* canvas = user->GetVideoCanvas();
canvas->subscribeWithView(hwnd, ZoomVideoSDKVideoAspect_PanAndScan, ZoomVideoSDKResolution_Auto);
```

### Raw Data Pipe (Advanced)
```cpp
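// You receive YUV420 frames and must render them yourself
class MyRenderer : public IZoomVideoSDKRawDataPipeDelegate {
public:
    void onRawDataFrameReceived(YUVRawDataI420* data) override {
        // Convert YUV to RGB, then render with GDI/DirectX/OpenGL
    }
    void onRawDataStatusChanged(RawDataStatus status) override {
        // Handle on/off
    }
};

// Keep the renderer alive until after pipe->unSubscribe(myRenderer)
MyRenderer* myRenderer = new MyRenderer();
IZoomVideoSDKRawDataPipe* pipe = user->GetVideoPipe();
pipe->subscribe(ZoomVideoSDKResolution_720P, myRenderer);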
```
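
The YUV-to-RGB step can be sketched with the common integer approximation of BT.601. Limited-range BT.601 and tightly packed planes are assumptions about the frames, and `i420ToBgra` is a hypothetical helper. It favors clarity over speed.

```cpp
#include <cassert>
#include <cstddef>
#include <cstdint>
#include <vector>

// Scales an 8.8 fixed-point value down to a byte, clamped to 0..255.
static std::uint8_t clampToByte(int fixedPoint) {
    if (fixedPoint < 0) return 0;
    const int value = fixedPoint >> 8;
    return static_cast<std::uint8_t>(value > 255 ? 255 : value);
}

// Hypothetical helper: I420 to 32-bit BGRA, top row first.
// Assumptions: limited-range BT.601, no row padding in any plane.
std::vector<std::uint8_t> i420ToBgra(const std::uint8_t* yPlane, const std::uint8_t* uPlane,
                                     const std::uint8_t* vPlane, int width, int height) {
    assert(width > 0 && height > 0);
    const int chromaWidth = (width + 1) / 2;
    std::vector<std::uint8_t> out(static_cast<std::size_t>(width) * height * 4);
    std::size_t pos = 0;
    for (int row = 0; row < height; row++) {
        for (int col = 0; col < width; col++) {
            // Each U/V sample covers a 2x2 block of luma samples.
            const int chroma = (row / 2) * chromaWidth + col / 2;
            const int c = yPlane[row * width + col] - 16;
            const int d = uPlane[chroma] - 128;
            const int e = vPlane[chroma] - 128;
            out[pos++] = clampToByte(298 * c + 516 * d + 128);            // B
            out[pos++] = clampToByte(298 * c - 100 * d - 208 * e + 128);  // G
            out[pos++] = clampToByte(298 * c + 409 * e + 128);            // R
            out[pos++] = 255;                                             // A
        }
    }
    return out;
}
```

The byte order matches a 32-bit `BI_RGB` DIB, so the buffer can be drawn with `StretchDIBits` using a negative `biHeight` (top-down). Cast the SDK's `char*` buffers to `const std::uint8_t*` so values above 127 are not read as negative.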

---

## Complete Class List

### Core SDK

| Class | Description |
|-------|-------------|
| `IZoomVideoSDK` | Main singleton object - session creation, callbacks, features |
| `IZoomVideoSDKSession` | Session information interface |
| `IZoomVideoSDKDelegate` | Event callbacks for session events |
| `IZoomVideoSDKUser` | User object interface |
| `IZoomVideoSDKUserHelper` | User management helper |

### Raw Data Interfaces

| Class | Description |
|-------|-------------|
| `AudioRawData` | Audio raw data handler (PCM 16-bit) |
| `YUVRawDataI420` | YUV raw data handler (I420 format) |
| `YUVProcessDataI420` | YUV processing data |
| `IZoomVideoSDKRawDataPipe` | Video/share raw data pipe |
| `IZoomVideoSDKRawDataPipeDelegate` | Video/share raw data sink |
| `IYUVRawDataI420Converter` | I420 YUV converter |

### Virtual Devices

| Class | Description |
|-------|-------------|
| `IZoomVideoSDKVirtualAudioMic` | Virtual audio microphone for injection |
| `IZoomVideoSDKVirtualAudioSpeaker` | Virtual audio speaker |
| `IZoomVideoSDKVideoSource` | Video source for injection |
| `IZoomVideoSDKVideoSourcePreProcessor` | Video preprocessing |
| `IZoomVideoSDKShareSource` | Share source for injection |
| `IZoomVideoSDKSharePreprocessor` | Share preprocessing |

### Senders

| Class | Description |
|-------|-------------|
| `IZoomVideoSDKAudioSender` | Audio raw data sender |
| `IZoomVideoSDKVideoSender` | Video raw data sender |
| `IZoomVideoSDKShareSender` | Share raw data sender |
| `IZoomVideoSDKShareAudioSender` | Share audio sender |
| `IZoomVideoSDKShareAudioSource` | Share audio source |

### Helpers

| Class | Description |
|-------|-------------|
| `IZoomVideoSDKAudioHelper` | Audio controls |
| `IZoomVideoSDKVideoHelper` | Video/camera controls |
| `IZoomVideoSDKShareHelper` | Screen sharing |
| `IZoomVideoSDKChatHelper` | Chat messaging |
| `IZoomVideoSDKRecordingHelper` | Cloud recording |
| `IZoomVideoSDKLiveStreamHelper` | RTMP live streaming |
| `IZoomVideoSDKLiveTranscriptionHelper` | Live transcription |
| `IZoomVideoSDKPhoneHelper` | Phone dial-out |
| `IZoomVideoSDKCmdChannel` | Command channel |
| `IZoomVideoSDKCRCHelper` | CRC (H.323/SIP room device) calling |
| `IZoomVideoSDKWhiteboardHelper` | Whiteboard |
| `IZoomVideoSDKAnnotationHelper` | Annotations |
| `IZoomVideoSDKNetworkConnectionHelper` | Network connection |
| `IZoomVideoSDKSubSessionHelper` | Subsession helper |
| `IZoomVideoSDKSubSessionManager` | Subsession manager |
| `IZoomVideoSDKRTMSHelper` | Real-time media streams |
| `IZoomVideoSDKIncomingLiveStreamHelper` | Incoming live stream |

### Settings Helpers

| Class | Description |
|-------|-------------|
| `IZoomVideoSDKAudioSettingHelper` | Audio settings |
| `IZoomVideoSDKVideoSettingHelper` | Video settings |
| `IZoomVideoSDKShareSettingHelper` | Share settings |
| `IZoomVideoSDKTestAudioDeviceHelper` | Audio device testing |

### Devices

| Class | Description |
|-------|-------------|
| `IZoomVideoSDKCameraDevice` | Camera device |
| `IZoomVideoSDKMicDevice` | Microphone device |
| `IZoomVideoSDKSpeakerDevice` | Speaker device |
| `IVirtualBackgroundItem` | Virtual background item |

### Streaming

| Class | Description |
|-------|-------------|
| `IZoomVideoSDKBroadcastStreamingController` | Broadcast controller |
| `IZoomVideoSDKBroadcastStreamingViewer` | Broadcast viewer |
| `IZoomVideoSDKBroadcastStreamingAudioCallback` | Broadcast audio callback |
| `IZoomVideoSDKBroadcastStreamingVideoCallback` | Broadcast video callback |

### Session & Messages

| Class | Description |
|-------|-------------|
| `IZoomVideoSDKChatMessage` | Chat message |
| `ILiveTranscriptionLanguage` | Transcription language |
| `ILiveTranscriptionMessageInfo` | Transcription message |
| `IZoomVideoSDKSessionDialInNumberInfo` | Dial-in info |
| `IZoomVideoSDKPhoneSupportCountryInfo` | Phone country info |

### Subsessions

| Class | Description |
|-------|-------------|
| `ISubSessionKit` | Subsession kit |
| `ISubSessionUser` | Subsession user |
| `ISubSessionUserHelpRequestHandler` | Help request handler |
| `IZoomVideoSDKSubSessionParticipant` | Subsession participant |

### File Transfer

| Class | Description |
|-------|-------------|
| `IZoomVideoSDKFileTransferBaseInfo` | File transfer base info |
| `IZoomVideoSDKSendFile` | Send file interface |
| `IZoomVideoSDKReceiveFile` | Receive file interface |

### Handlers

| Class | Description |
|-------|-------------|
| `IZoomVideoSDKPasswordHandler` | Password handler |
| `IZoomVideoSDKRecordingConsentHandler` | Recording consent |
| `IZoomVideoSDKCameraControlRequestHandler` | Camera control requests |
| `IZoomVideoSDKRemoteCameraControlHelper` | Remote camera control |
| `IZoomVideoSDKProxySettingHandler` | Proxy settings |
| `IZoomVideoSDKSSLCertificateInfo` | SSL certificate info |

### Canvas & Actions

| Class | Description |
|-------|-------------|
| `IZoomVideoSDKCanvas` | Video/share canvas |
| `IZoomVideoSDKShareAction` | Share action |
| `IMonitorListBuilder` | Monitor list builder |

### Utilities

| Class | Description |
|-------|-------------|
| `IVideoSDKVector` | SDK vector collection |

---

## Structures

### Initialization

```cpp
struct ZoomVideoSDKInitParams {
    const zchar_t* domain;               // Required: L"https://zoom.us"
    bool enableLog;                      // Enable logging
    const zchar_t* logFilePrefix;        // Log file prefix
    ZoomVideoSDKRawDataMemoryMode videoRawDataMemoryMode;
    ZoomVideoSDKRawDataMemoryMode shareRawDataMemoryMode;
    ZoomVideoSDKRawDataMemoryMode audioRawDataMemoryMode;
    bool enableIndirectRawdata;          // Indirect raw data access
    ZoomVideoSDKExtendParams* extendParams; // Extended parameters
};

struct ZoomVideoSDKExtendParams {
    const zchar_t* speakerTestFilePath;
    // Additional extended parameters
};
```

### Session Context

```cpp
struct ZoomVideoSDKSessionContext {
    const zchar_t* sessionName;          // Required
    const zchar_t* sessionPassword;      // Optional
    const zchar_t* userName;             // Required
    const zchar_t* token;                // Required: JWT
    unsigned int sessionIdleTimeoutMins; // 0 = never timeout, default 40
    bool autoLoadMutliStream;            // Auto-load multiple streams
    
    ZoomVideoSDKVideoOption videoOption;
    ZoomVideoSDKAudioOption audioOption;
    
    IZoomVideoSDKVideoSource* externalVideoSource;
    IZoomVideoSDKVirtualAudioMic* virtualAudioMic;
    IZoomVideoSDKVirtualAudioSpeaker* virtualAudioSpeaker;
    IZoomVideoSDKVideoSourcePreProcessor* preProcessor;
};

struct ZoomVideoSDKVideoOption {
    bool localVideoOn;                   // Start with video on
};

struct ZoomVideoSDKAudioOption {
    bool connect;                        // Connect to audio
    bool mute;                           // Start muted
};
```
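
The context stores raw string pointers, so the strings must stay alive at least until `joinSession` returns. A minimal sketch of one way to own them follows, using wide (`wchar_t`) strings for `zchar_t`. `SessionContext` mirrors a subset of the struct above; `JoinConfig` and the chosen audio/video defaults are hypothetical.

```cpp
#include <cassert>
#include <string>

// Local mirror of a subset of ZoomVideoSDKSessionContext.
struct SessionContext {
    const wchar_t* sessionName = nullptr;
    const wchar_t* sessionPassword = nullptr;
    const wchar_t* userName = nullptr;
    const wchar_t* token = nullptr;
    unsigned int sessionIdleTimeoutMins = 40;
    struct { bool localVideoOn = false; } videoOption;
    struct { bool connect = false; bool mute = false; } audioOption;
};

// Hypothetical owner of the strings the context points into.
struct JoinConfig {
    std::wstring sessionName, userName, token, password;

    // The three required fields must be non-empty.
    bool isValid() const {
        return !sessionName.empty() && !userName.empty() && !token.empty();
    }

    // The result is valid only while this object is alive and unmodified.
    SessionContext toContext() const {
        assert(isValid());
        SessionContext ctx;
        ctx.sessionName = sessionName.c_str();
        ctx.userName = userName.c_str();
        ctx.token = token.c_str();
        ctx.sessionPassword = password.c_str();  // Optional
        ctx.videoOption.localVideoOn = false;  // Example default: camera off
        ctx.audioOption.connect = true;        // Example default: join audio muted
        ctx.audioOption.mute = true;
        return ctx;
    }
};
```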

### Statistics

```cpp
struct ZoomVideoSDKSessionAudioStatisticInfo {
    int frequency;
    int latency;
    int Jitter;
    float packetLossAvg;
    float packetLossMax;
};

struct ZoomVideoSDKSessionASVStatisticInfo {
    int frame_width;
    int frame_height;
    int fps;
    int latency;
    int Jitter;
    float packetLossAvg;
    float packetLossMax;
};

// Aliases
typedef ZoomVideoSDKSessionASVStatisticInfo _SessionASVStatisticInfo;
typedef ZoomVideoSDKSessionAudioStatisticInfo _SessionAudioStatisticInfo;

struct ZoomVideoSDKVideoStatisticInfo {
    int width;
    int height;
    int fps;
    int bps;
};

struct ZoomVideoSDKShareStatisticInfo {
    int width;
    int height;
    int fps;
    int bps;
};
```

### Video/Audio Status

```cpp
struct ZoomVideoSDKVideoStatus {
    bool isOn;
    bool hasSource;
};

struct ZoomVideoSDKAudioStatus {
    bool isMuted;
    bool isAudioConnected;
    ZoomVideoSDKAudioType audioType;
};

struct VideoSourceCapability {
    unsigned int width;
    unsigned int height;
    unsigned int frame;  // FPS
};
```

### Live Streaming

```cpp
struct ZoomVideoSDKLiveStreamParams {
    const zchar_t* streamUrl;           // RTMP URL
    const zchar_t* streamKey;           // Stream key
    const zchar_t* broadcastUrl;        // Broadcast URL
};

struct ZoomVideoSDKLiveStreamSetting {
    // Live stream settings
};

struct IncomingLiveStreamStatus {
    // Incoming stream status
};
```

### Share

```cpp
struct ZoomVideoSDKShareOption {
    bool isWithDeviceAudio;
    bool isOptimizeForSharedVideo;
};

struct ZoomVideoSDKShareCursorData {
    int x;
    int y;
    // Cursor information
};

struct ZoomVideoSDKSharePreprocessParam {
    // Preprocessing parameters
};
```

### File Transfer

```cpp
struct FileTransferProgress {
    unsigned long long transferredSize;
    unsigned long long totalSize;
    float percentage;
};

struct ZoomVideoSDKFileStatus {
    // File transfer status
};
```

### Misc

```cpp
struct ZoomVideoSDKViewSize {
    int width;
    int height;
};

struct tagVideoPreferenceSetting {
    // Video preference settings
};

struct tagProxySettings {
    // Proxy configuration
};

struct InvitePhoneUserInfo {
    const zchar_t* countryCode;
    const zchar_t* phoneNumber;
    const zchar_t* displayName;
};

struct ZoomVideoSDKSteamingJoinContext {
    // Streaming join context
};
```

---

## IZoomVideoSDK (Main Interface)

```cpp
class IZoomVideoSDK {
public:
    // Lifecycle
    virtual ZoomVideoSDKErrors initialize(ZoomVideoSDKInitParams& params) = 0;
    virtual ZoomVideoSDKErrors cleanup() = 0;
    
    // Session management
    virtual IZoomVideoSDKSession* joinSession(ZoomVideoSDKSessionContext& params) = 0;
    virtual ZoomVideoSDKErrors leaveSession(bool end) = 0;
    virtual IZoomVideoSDKSession* getSessionInfo() = 0;
    virtual bool isInSession() = 0;
    
    // Listeners
    virtual void addListener(IZoomVideoSDKDelegate* listener) = 0;
    virtual void removeListener(IZoomVideoSDKDelegate* listener) = 0;
    
    // Helpers
    virtual IZoomVideoSDKAudioHelper* getAudioHelper() = 0;
    virtual IZoomVideoSDKVideoHelper* getVideoHelper() = 0;
    virtual IZoomVideoSDKUserHelper* getUserHelper() = 0;
    virtual IZoomVideoSDKShareHelper* getShareHelper() = 0;
    virtual IZoomVideoSDKRecordingHelper* getRecordingHelper() = 0;
    virtual IZoomVideoSDKLiveStreamHelper* getLiveStreamHelper() = 0;
    virtual IZoomVideoSDKChatHelper* getChatHelper() = 0;
    virtual IZoomVideoSDKCmdChannel* getCmdChannel() = 0;
    virtual IZoomVideoSDKPhoneHelper* getPhoneHelper() = 0;
    virtual IZoomVideoSDKLiveTranscriptionHelper* getLiveTranscriptionHelper() = 0;
    virtual IZoomVideoSDKCRCHelper* getCRCHelper() = 0;
    virtual IZoomVideoSDKWhiteboardHelper* getWhiteboardHelper() = 0;
    virtual IZoomVideoSDKSubSessionHelper* getSubSessionHelper() = 0;
    virtual IZoomVideoSDKRTMSHelper* getRealTimeMediaStreamsHelper() = 0;
    virtual IZoomVideoSDKIncomingLiveStreamHelper* getIncomingLiveStreamHelper() = 0;
    
    // Settings
    virtual IZoomVideoSDKAudioSettingHelper* getAudioSettingHelper() = 0;
    virtual IZoomVideoSDKVideoSettingHelper* getVideoSettingHelper() = 0;
    virtual IZoomVideoSDKShareSettingHelper* getShareSettingHelper() = 0;
    virtual IZoomVideoSDKTestAudioDeviceHelper* GetAudioDeviceTestHelper() = 0;
    virtual IZoomVideoSDKNetworkConnectionHelper* getNetworkConnectionHelper() = 0;
    
    // Utilities
    virtual const zchar_t* getSDKVersion() = 0;
    virtual const zchar_t* exportLog() = 0;
    virtual ZoomVideoSDKErrors cleanAllExportedLogs() = 0;
};
```

### Factory Functions

```cpp
// Create SDK object
IZoomVideoSDK* CreateZoomVideoSDKObj();

// Destroy SDK object
void DestroyZoomVideoSDKObj();
```
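
The create/destroy pair fits RAII: a custom deleter keeps teardown from being skipped on an early return. This sketch assumes `cleanup()` should run before the destroy call; `FakeSdk`, `createSdk`, `destroySdk`, `SdkDeleter`, and `SdkPtr` are hypothetical stand-ins for the SDK object and factory functions.

```cpp
#include <cassert>
#include <memory>
#include <string>
#include <vector>

std::vector<std::string> g_calls;  // Records call order for the demo

// Hypothetical stand-ins for IZoomVideoSDK and its factory functions.
struct FakeSdk {
    void cleanup() { g_calls.push_back("cleanup"); }
};

FakeSdk* createSdk() {
    static FakeSdk instance;  // Singleton, owned by the library
    g_calls.push_back("create");
    return &instance;
}

void destroySdk() { g_calls.push_back("destroy"); }

// The destroy function takes no argument, so the deleter never calls delete.
struct SdkDeleter {
    void operator()(FakeSdk* sdk) const {
        assert(sdk != nullptr);  // unique_ptr skips the deleter for nullptr
        sdk->cleanup();          // Assumption: clean up before destroying
        destroySdk();
    }
};

using SdkPtr = std::unique_ptr<FakeSdk, SdkDeleter>;
```

Leaving the session is deliberately left out of the deleter; it is likely safer to call `leaveSession` and wait for `onSessionLeave` before the pointer goes out of scope.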

---

## IZoomVideoSDKDelegate (Callbacks)

```cpp
class IZoomVideoSDKDelegate {
public:
    // Session callbacks
    virtual void onSessionJoin() = 0;
    virtual void onSessionLeave() = 0;
    virtual void onSessionLeave(ZoomVideoSDKSessionLeaveReason eReason) = 0;
    virtual void onError(ZoomVideoSDKErrors errorCode, int detailErrorCode) = 0;
    virtual void onSessionNeedPassword(IZoomVideoSDKPasswordHandler* handler) = 0;
    virtual void onSessionPasswordWrong(IZoomVideoSDKPasswordHandler* handler) = 0;
    
    // User callbacks
    virtual void onUserJoin(IZoomVideoSDKUserHelper* pUserHelper,
                           IVideoSDKVector<IZoomVideoSDKUser*>* userList) = 0;
    virtual void onUserLeave(IZoomVideoSDKUserHelper* pUserHelper,
                            IVideoSDKVector<IZoomVideoSDKUser*>* userList) = 0;
    virtual void onUserHostChanged(IZoomVideoSDKUserHelper* pUserHelper,
                                  IZoomVideoSDKUser* pUser) = 0;
    virtual void onUserManagerChanged(IZoomVideoSDKUser* pUser) = 0;
    virtual void onUserNameChanged(IZoomVideoSDKUser* pUser) = 0;
    
    // Video callbacks
    virtual void onUserVideoStatusChanged(IZoomVideoSDKVideoHelper* pVideoHelper,
                                         IVideoSDKVector<IZoomVideoSDKUser*>* userList) = 0;
    virtual void onSpotlightVideoChanged(IZoomVideoSDKVideoHelper* pVideoHelper,
                                        IVideoSDKVector<IZoomVideoSDKUser*>* userList) = 0;
    
    // Audio callbacks
    virtual void onUserAudioStatusChanged(IZoomVideoSDKAudioHelper* pAudioHelper,
                                         IVideoSDKVector<IZoomVideoSDKUser*>* userList) = 0;
    virtual void onUserActiveAudioChanged(IZoomVideoSDKAudioHelper* pAudioHelper,
                                         IVideoSDKVector<IZoomVideoSDKUser*>* list) = 0;
    
    // Raw audio callbacks
    virtual void onMixedAudioRawDataReceived(AudioRawData* data_) = 0;
    virtual void onOneWayAudioRawDataReceived(AudioRawData* data_,
                                             IZoomVideoSDKUser* pUser) = 0;
    virtual void onSharedAudioRawDataReceived(AudioRawData* data_) = 0;
    
    // Share callbacks
    virtual void onUserShareStatusChanged(IZoomVideoSDKShareHelper* pShareHelper,
                                         IZoomVideoSDKUser* pUser,
                                         IZoomVideoSDKShareAction* pShareAction) = 0;
    virtual void onShareContentChanged(IZoomVideoSDKShareHelper* pShareHelper,
                                      IZoomVideoSDKUser* pUser,
                                      IZoomVideoSDKShareAction* pShareAction) = 0;
    virtual void onFailedToStartShare(IZoomVideoSDKShareHelper* pShareHelper,
                                     IZoomVideoSDKUser* pUser) = 0;
    virtual void onShareContentSizeChanged(IZoomVideoSDKShareHelper* pShareHelper,
                                          IZoomVideoSDKUser* pUser,
                                          IZoomVideoSDKShareAction* pShareAction) = 0;
    
    // Chat callbacks
    virtual void onChatNewMessageNotify(IZoomVideoSDKChatHelper* pChatHelper,
                                       IZoomVideoSDKChatMessage* messageItem) = 0;
    virtual void onChatMsgDeleteNotification(IZoomVideoSDKChatHelper* pChatHelper,
                                            const zchar_t* msgID,
                                            ZoomVideoSDKChatMessageDeleteType deleteBy) = 0;
    virtual void onChatPrivilegeChanged(IZoomVideoSDKChatHelper* pChatHelper,
                                       ZoomVideoSDKChatPrivilegeType privilege) = 0;
    
    // Command channel callbacks
    virtual void onCommandReceived(IZoomVideoSDKUser* sender, const zchar_t* strCmd) = 0;
    virtual void onCommandChannelConnectResult(bool isSuccess) = 0;
    
    // Recording callbacks
    virtual void onCloudRecordingStatus(RecordingStatus status,
                                       IZoomVideoSDKRecordingConsentHandler* pHandler) = 0;
    virtual void onUserRecordingConsent(IZoomVideoSDKUser* pUser) = 0;
    
    // Host request callbacks
    virtual void onHostAskUnmute() = 0;
    
    // Live stream callbacks
    virtual void onLiveStreamStatusChanged(IZoomVideoSDKLiveStreamHelper* pLiveStreamHelper,
                                          ZoomVideoSDKLiveStreamStatus status) = 0;
    
    // Live transcription callbacks
    virtual void onLiveTranscriptionStatus(ZoomVideoSDKLiveTranscriptionStatus status) = 0;
    virtual void onOriginalLanguageMsgReceived(ILiveTranscriptionMessageInfo* messageInfo) = 0;
    virtual void onLiveTranscriptionMsgInfoReceived(ILiveTranscriptionMessageInfo* messageInfo) = 0;
    virtual void onLiveTranscriptionMsgError(ILiveTranscriptionLanguage* spokenLanguage,
                                            ILiveTranscriptionLanguage* transcriptLanguage) = 0;
    
    // Phone callbacks
    virtual void onInviteByPhoneStatus(PhoneStatus status, PhoneFailedReason reason) = 0;
    virtual void onCalloutJoinSuccess(IZoomVideoSDKUser* pUser, const zchar_t* phoneNumber) = 0;
    
    // Camera control callbacks
    virtual void onCameraControlRequestResult(IZoomVideoSDKUser* pUser, bool isApproved) = 0;
    virtual void onCameraControlRequestReceived(IZoomVideoSDKUser* pUser,
                                               ZoomVideoSDKCameraControlRequestType requestType,
                                               IZoomVideoSDKCameraControlRequestHandler* handler) = 0;
    
    // Remote control callbacks
    virtual void onRemoteControlStatus(IZoomVideoSDKUser* pUser,
                                      IZoomVideoSDKShareAction* pShareAction,
                                      ZoomVideoSDKRemoteControlStatus status) = 0;
    virtual void onRemoteControlRequestReceived(IZoomVideoSDKUser* pUser,
                                               IZoomVideoSDKShareAction* pShareAction,
                                               IZoomVideoSDKRemoteControlRequestHandler* handler) = 0;
    virtual void onRemoteControlServiceInstallResult(bool bSuccess) = 0;
    
    // Multi-camera callbacks
    virtual void onMultiCameraStreamStatusChanged(ZoomVideoSDKMultiCameraStreamStatus status,
                                                 IZoomVideoSDKUser* pUser,
                                                 IZoomVideoSDKRawDataPipe* pVideoPipe) = 0;
    
    // Device callbacks
    virtual void onMicSpeakerVolumeChanged(unsigned int micVolume,
                                          unsigned int speakerVolume) = 0;
    virtual void onAudioDeviceStatusChanged(ZoomVideoSDKAudioDeviceType type,
                                           ZoomVideoSDKAudioDeviceStatus status) = 0;
    virtual void onTestMicStatusChanged(ZoomVideoSDK_TESTMIC_STATUS status) = 0;
    virtual void onSelectedAudioDeviceChanged() = 0;
    virtual void onCameraListChanged() = 0;
    
    // Network callbacks
    virtual void onUserVideoNetworkStatusChanged(ZoomVideoSDKNetworkStatus status,
                                                IZoomVideoSDKUser* pUser) = 0;
    virtual void onProxyDetectComplete() = 0;
    virtual void onProxySettingNotification(IZoomVideoSDKProxySettingHandler* handler) = 0;
    virtual void onSSLCertVerifiedFailNotification(IZoomVideoSDKSSLCertificateInfo* info) = 0;
    
    // CRC callbacks
    virtual void onCallCRCDeviceStatusChanged(ZoomVideoSDKCRCCallStatus status) = 0;
    
    // Canvas callbacks
    virtual void onVideoCanvasSubscribeFail(ZoomVideoSDKSubscribeFailReason fail_reason,
                                           IZoomVideoSDKUser* pUser, void* handle) = 0;
    virtual void onShareCanvasSubscribeFail(IZoomVideoSDKUser* pUser, void* handle,
                                           IZoomVideoSDKShareAction* pShareAction) = 0;
    
    // Annotation callbacks
    virtual void onAnnotationHelperCleanUp(IZoomVideoSDKAnnotationHelper* helper) = 0;
    virtual void onAnnotationPrivilegeChange(IZoomVideoSDKUser* pUser,
                                            IZoomVideoSDKShareAction* pShareAction) = 0;
    virtual void onAnnotationHelperActived(void* handle) = 0;
    
    // File transfer callbacks
    virtual void onSendFileStatus(IZoomVideoSDKSendFile* file,
                                 const FileTransferStatus& status) = 0;
    virtual void onReceiveFileStatus(IZoomVideoSDKReceiveFile* file,
                                    const FileTransferStatus& status) = 0;
    
    // Misc callbacks
    virtual void onVideoAlphaChannelStatusChanged(bool isAlphaModeOn) = 0;
    
    // Incoming live stream callbacks
    virtual void onBindIncomingLiveStreamResponse(bool bSuccess, const zchar_t* strStreamKeyID) = 0;
    virtual void onUnbindIncomingLiveStreamResponse(bool bSuccess, const zchar_t* strStreamKeyID) = 0;
    virtual void onIncomingLiveStreamStatusResponse(bool bSuccess,
                                                    IVideoSDKVector<IncomingLiveStreamStatus>* list) = 0;
    virtual void onStartIncomingLiveStreamResponse(bool bSuccess, const zchar_t* strStreamKeyID) = 0;
    virtual void onStopIncomingLiveStreamResponse(bool bSuccess, const zchar_t* strStreamKeyID) = 0;
};
```
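
One way to handle `onVideoCanvasSubscribeFail` is to record the failed user/handle pair and retry later from your own loop instead of resubscribing inside the callback. A minimal sketch, assuming callbacks may arrive on a different thread than the one that retries; `SubscribeRetryQueue` and its methods are hypothetical, not SDK types.

```cpp
#include <algorithm>
#include <mutex>
#include <vector>

class IZoomVideoSDKUser;  // Opaque here; the SDK headers define it

// Hypothetical helper (not part of the SDK)
class SubscribeRetryQueue {
public:
    struct Item {
        IZoomVideoSDKUser* user;
        void* handle;
    };

    // Record a failed subscription; duplicate pairs are ignored
    void push(IZoomVideoSDKUser* user, void* handle) {
        std::lock_guard<std::mutex> lock(mutex_);
        for (const Item& item : items_) {
            if (item.user == user && item.handle == handle) return;
        }
        items_.push_back({user, handle});
    }

    // Drop every pending retry for one user
    void forget(IZoomVideoSDKUser* user) {
        std::lock_guard<std::mutex> lock(mutex_);
        items_.erase(std::remove_if(items_.begin(), items_.end(),
                                    [user](const Item& item) { return item.user == user; }),
                     items_.end());
    }

    // Return all pending retries and leave the queue empty
    std::vector<Item> drain() {
        std::lock_guard<std::mutex> lock(mutex_);
        std::vector<Item> out;
        out.swap(items_);
        return out;
    }

private:
    std::mutex mutex_;
    std::vector<Item> items_;
};
```

Call `push(pUser, handle)` from the failure callback, `drain()` from a timer, and `forget(pUser)` when that user leaves, since the pointer should not be assumed valid afterward.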

---

## Raw Data Interfaces

### AudioRawData

```cpp
class AudioRawData {
public:
    virtual char* GetBuffer() = 0;            // PCM 16-bit buffer
    virtual unsigned int GetBufferLen() = 0;  // Buffer length in bytes
    virtual unsigned int GetSampleRate() = 0; // Sample rate (Hz)
    virtual unsigned int GetChannelNum() = 0; // Channels (1=mono, 2=stereo)
    virtual unsigned long long GetTimeStamp() = 0;
};
```
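
Because each sample is 16 bits, the buffer length, channel count, and sample rate together give a chunk's duration. A minimal sketch for signed, little-endian samples; `DurationMs` and `PeakAmplitude` are hypothetical helpers, and the trimmed `AudioRawData` stands in for the SDK header.

```cpp
#include <algorithm>
#include <cstdint>
#include <cstdlib>
#include <cstring>

// Trimmed stand-in so the sketch compiles without the SDK
class AudioRawData {
public:
    virtual ~AudioRawData() = default;
    virtual char* GetBuffer() = 0;
    virtual unsigned int GetBufferLen() = 0;
    virtual unsigned int GetSampleRate() = 0;
    virtual unsigned int GetChannelNum() = 0;
};

// Hypothetical helper: bytes -> sample frames -> milliseconds
double DurationMs(AudioRawData& data) {
    const unsigned int bytesPerFrame = data.GetChannelNum() * 2;  // 2 bytes per sample
    if (bytesPerFrame == 0 || data.GetSampleRate() == 0) return 0.0;
    const unsigned int frames = data.GetBufferLen() / bytesPerFrame;
    return 1000.0 * frames / data.GetSampleRate();
}

// Hypothetical helper: largest absolute sample value across all channels
int PeakAmplitude(AudioRawData& data) {
    const char* buf = data.GetBuffer();
    const unsigned int len = data.GetBufferLen();
    int peak = 0;
    for (unsigned int i = 0; i + 1 < len; i += 2) {
        std::int16_t sample;
        std::memcpy(&sample, buf + i, sizeof(sample));  // Avoids unaligned reads
        peak = std::max(peak, std::abs(static_cast<int>(sample)));
    }
    return peak;
}
```

For example, a 640-byte mono buffer at 32000 Hz holds 320 samples, or 10 ms of audio.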

### YUVRawDataI420

```cpp
class YUVRawDataI420 {
public:
    virtual char* GetYBuffer() = 0;          // Luma plane (full resolution)
    virtual char* GetUBuffer() = 0;          // Chroma plane (half width, half height)
    virtual char* GetVBuffer() = 0;          // Chroma plane (half width, half height)
    virtual char* GetAlphaBuffer() = 0;      // Optional alpha channel
    virtual char* GetBuffer() = 0;           // Full YUV buffer
    virtual unsigned int GetBufferLen() = 0;
    virtual unsigned int GetStreamWidth() = 0;
    virtual unsigned int GetStreamHeight() = 0;
    virtual unsigned int GetRotation() = 0;  // Degrees: 0, 90, 180, 270
    virtual unsigned long long GetSourceID() = 0;
    virtual unsigned long long GetTimeStamp() = 0;
    virtual bool IsLimitedI420() = 0;        // Limited range vs. full range
    
    // Reference counting
    virtual bool CanAddRef() = 0;
    virtual bool AddRef() = 0;
    virtual int Release() = 0;
};
```
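
The reference-counting methods fit an RAII wrapper that guarantees `Release()` runs exactly once. A minimal sketch, assuming a successful `AddRef()` keeps the frame alive until the matching `Release()`; `FrameRef` and `RetainFrame` are hypothetical names, and the trimmed class stands in for the SDK header.

```cpp
#include <memory>

// Trimmed stand-in so the sketch compiles without the SDK
class YUVRawDataI420 {
public:
    virtual ~YUVRawDataI420() = default;
    virtual bool CanAddRef() = 0;
    virtual bool AddRef() = 0;
    virtual int Release() = 0;
};

// Hypothetical deleter: gives the reference back instead of deleting
struct FrameReleaser {
    void operator()(YUVRawDataI420* frame) const { frame->Release(); }
};

using FrameRef = std::unique_ptr<YUVRawDataI420, FrameReleaser>;

// Hypothetical helper: returns an empty FrameRef if the frame cannot be retained
FrameRef RetainFrame(YUVRawDataI420* frame) {
    if (frame && frame->CanAddRef() && frame->AddRef()) {
        return FrameRef(frame);
    }
    return nullptr;
}
```

When the result is empty, copying the bytes from `GetBuffer()` before the callback returns is the safer fallback.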

### IZoomVideoSDKRawDataPipeDelegate

```cpp
enum RawDataStatus {
    RawData_On,
    RawData_Off
};

class IZoomVideoSDKRawDataPipeDelegate {
public:
    virtual void onRawDataFrameReceived(YUVRawDataI420* data) = 0;
    virtual void onRawDataStatusChanged(RawDataStatus status) = 0;
};
```
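
A pipe delegate can copy each frame and let a renderer read the newest one on its own schedule. A minimal sketch, assuming the frame pointer is valid only during the callback and that callbacks may run on another thread; `LatestFrameSink` is hypothetical, and the trimmed declarations stand in for the SDK headers.

```cpp
#include <mutex>
#include <vector>

// Trimmed stand-ins so the sketch compiles without the SDK
class YUVRawDataI420 {
public:
    virtual ~YUVRawDataI420() = default;
    virtual char* GetBuffer() = 0;
    virtual unsigned int GetBufferLen() = 0;
    virtual unsigned int GetStreamWidth() = 0;
    virtual unsigned int GetStreamHeight() = 0;
};

enum RawDataStatus { RawData_On, RawData_Off };

class IZoomVideoSDKRawDataPipeDelegate {
public:
    virtual ~IZoomVideoSDKRawDataPipeDelegate() = default;
    virtual void onRawDataFrameReceived(YUVRawDataI420* data) = 0;
    virtual void onRawDataStatusChanged(RawDataStatus status) = 0;
};

// Hypothetical delegate that keeps a private copy of the newest frame
class LatestFrameSink : public IZoomVideoSDKRawDataPipeDelegate {
public:
    struct Frame {
        std::vector<char> bytes;
        unsigned int width = 0;
        unsigned int height = 0;
    };

    void onRawDataFrameReceived(YUVRawDataI420* data) override {
        if (!data || !data->GetBuffer()) return;
        const char* src = data->GetBuffer();
        std::lock_guard<std::mutex> lock(mutex_);
        latest_.bytes.assign(src, src + data->GetBufferLen());
        latest_.width = data->GetStreamWidth();
        latest_.height = data->GetStreamHeight();
    }

    void onRawDataStatusChanged(RawDataStatus status) override {
        if (status != RawData_Off) return;
        std::lock_guard<std::mutex> lock(mutex_);
        latest_ = Frame();  // Clear so a stale frame is not drawn
    }

    // Returns a copy; empty bytes means there is nothing to draw
    Frame snapshot() const {
        std::lock_guard<std::mutex> lock(mutex_);
        return latest_;
    }

private:
    mutable std::mutex mutex_;
    Frame latest_;
};
```

Keeping only the newest frame drops intermediate frames when rendering is slow, which avoids an ever-growing queue.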

---

## Virtual Device Interfaces

### IZoomVideoSDKVirtualAudioMic

```cpp
class IZoomVideoSDKAudioSender;  // Forward declaration

class IZoomVideoSDKVirtualAudioMic {
public:
    virtual void onMicInitialize(IZoomVideoSDKAudioSender* sender) = 0;
    virtual void onMicStartSend() = 0;
    virtual void onMicStopSend() = 0;
    virtual void onMicUninitialized() = 0;
};

class IZoomVideoSDKAudioSender {
public:
    virtual ZoomVideoSDKErrors Send(char* data,
                                   unsigned int dataLength,
                                   int sampleRate) = 0;
};
```
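
The four mic callbacks describe a lifecycle: receive the sender, start, stop, and give the sender up. A minimal sketch, where `Send` takes 16-bit PCM with `dataLength` in bytes; `PcmMic` and `sendChunk` are hypothetical, and the trimmed declarations stand in for the SDK headers.

```cpp
#include <cstdint>
#include <mutex>
#include <vector>

// Trimmed stand-ins so the sketch compiles without the SDK
enum ZoomVideoSDKErrors {
    ZoomVideoSDKErrors_Success = 0,
    ZoomVideoSDKErrors_Wrong_Usage = 1
};

class IZoomVideoSDKAudioSender {
public:
    virtual ~IZoomVideoSDKAudioSender() = default;
    virtual ZoomVideoSDKErrors Send(char* data, unsigned int dataLength, int sampleRate) = 0;
};

class IZoomVideoSDKVirtualAudioMic {
public:
    virtual ~IZoomVideoSDKVirtualAudioMic() = default;
    virtual void onMicInitialize(IZoomVideoSDKAudioSender* sender) = 0;
    virtual void onMicStartSend() = 0;
    virtual void onMicStopSend() = 0;
    virtual void onMicUninitialized() = 0;
};

// Hypothetical mic that sends only between start and stop
class PcmMic : public IZoomVideoSDKVirtualAudioMic {
public:
    void onMicInitialize(IZoomVideoSDKAudioSender* sender) override {
        std::lock_guard<std::mutex> lock(mutex_);
        sender_ = sender;
    }
    void onMicStartSend() override {
        std::lock_guard<std::mutex> lock(mutex_);
        sending_ = true;
    }
    void onMicStopSend() override {
        std::lock_guard<std::mutex> lock(mutex_);
        sending_ = false;
    }
    void onMicUninitialized() override {
        std::lock_guard<std::mutex> lock(mutex_);
        sending_ = false;
        sender_ = nullptr;
    }

    // The lock keeps sender_ from being cleared in the middle of a send
    ZoomVideoSDKErrors sendChunk(std::vector<std::int16_t>& samples, int sampleRate) {
        std::lock_guard<std::mutex> lock(mutex_);
        if (!sending_ || !sender_) return ZoomVideoSDKErrors_Wrong_Usage;
        const auto bytes = static_cast<unsigned int>(samples.size() * sizeof(std::int16_t));
        return sender_->Send(reinterpret_cast<char*>(samples.data()), bytes, sampleRate);
    }

private:
    std::mutex mutex_;
    IZoomVideoSDKAudioSender* sender_ = nullptr;
    bool sending_ = false;
};
```

A capture thread would typically call `sendChunk` at a steady pace that matches the chunk duration.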

### IZoomVideoSDKVirtualAudioSpeaker

```cpp
class IZoomVideoSDKVirtualAudioSpeaker {
public:
    virtual void onVirtualSpeakerMixedAudioReceived(AudioRawData* data_) = 0;
    virtual void onVirtualSpeakerOneWayAudioReceived(AudioRawData* data_,
                                                    IZoomVideoSDKUser* pUser) = 0;
    virtual void onVirtualSpeakerSharedAudioReceived(AudioRawData* data_) = 0;
};
```
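
The three speaker callbacks deliver separate streams (mixed, per-user, and shared audio), so a receiver can keep one buffer for each. A minimal sketch that copies the data under a lock; `BufferingSpeaker` is hypothetical, and the trimmed declarations stand in for the SDK headers.

```cpp
#include <map>
#include <mutex>
#include <vector>

// Trimmed stand-ins so the sketch compiles without the SDK
class IZoomVideoSDKUser;

class AudioRawData {
public:
    virtual ~AudioRawData() = default;
    virtual char* GetBuffer() = 0;
    virtual unsigned int GetBufferLen() = 0;
};

class IZoomVideoSDKVirtualAudioSpeaker {
public:
    virtual ~IZoomVideoSDKVirtualAudioSpeaker() = default;
    virtual void onVirtualSpeakerMixedAudioReceived(AudioRawData* data_) = 0;
    virtual void onVirtualSpeakerOneWayAudioReceived(AudioRawData* data_,
                                                     IZoomVideoSDKUser* pUser) = 0;
    virtual void onVirtualSpeakerSharedAudioReceived(AudioRawData* data_) = 0;
};

// Hypothetical speaker that appends each stream to its own byte buffer
class BufferingSpeaker : public IZoomVideoSDKVirtualAudioSpeaker {
public:
    std::mutex mutex;  // Guards the buffers below
    std::vector<char> mixed;
    std::vector<char> shared;
    std::map<IZoomVideoSDKUser*, std::vector<char>> perUser;

    void onVirtualSpeakerMixedAudioReceived(AudioRawData* data_) override {
        std::lock_guard<std::mutex> lock(mutex);
        append(mixed, data_);
    }
    void onVirtualSpeakerOneWayAudioReceived(AudioRawData* data_,
                                             IZoomVideoSDKUser* pUser) override {
        std::lock_guard<std::mutex> lock(mutex);
        if (pUser) append(perUser[pUser], data_);
    }
    void onVirtualSpeakerSharedAudioReceived(AudioRawData* data_) override {
        std::lock_guard<std::mutex> lock(mutex);
        append(shared, data_);
    }

private:
    // Copies the PCM bytes out of the AudioRawData buffer
    static void append(std::vector<char>& dst, AudioRawData* data) {
        if (!data || !data->GetBuffer()) return;
        const char* src = data->GetBuffer();
        dst.insert(dst.end(), src, src + data->GetBufferLen());
    }
};
```

These buffers grow without bound, so a real receiver would flush them to disk or a consumer regularly.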

### IZoomVideoSDKVideoSource

```cpp
class IZoomVideoSDKVideoSender;  // Forward declaration

class IZoomVideoSDKVideoSource {
public:
    virtual void onInitialize(IZoomVideoSDKVideoSender* sender,
                             IVideoSDKVector<VideoSourceCapability>* supportCapList,
                             VideoSourceCapability& suggestCap) = 0;
    virtual void onPropertyChange(IVideoSDKVector<VideoSourceCapability>* supportCapList,
                                 VideoSourceCapability suggestCap) = 0;
    virtual void onStartSend() = 0;
    virtual void onStopSend() = 0;
    virtual void onUninitialized() = 0;
};

class IZoomVideoSDKVideoSender {
public:
    virtual ZoomVideoSDKErrors sendVideoFrame(char* frameBuffer,
                                             int width, int height,
                                             int frameLength,
                                             int rotation) = 0;
    // Alternative with Y, U, V planes
    virtual ZoomVideoSDKErrors sendVideoFrame(char* yBuffer, char* uBuffer, char* vBuffer,
                                             int width, int height,
                                             int frameLength,
                                             int rotation) = 0;
};
```
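
A custom video source stores the sender and suggested capability, then pushes frames only between `onStartSend` and `onStopSend`. A minimal single-threaded sketch that sends a black frame through the overload that takes separate Y, U, and V planes, passing the Y plane size as `frameLength`; `BlackFrameSource` is hypothetical.

```cpp
#include <algorithm>
#include <cstddef>
#include <vector>

// Trimmed stand-ins so the sketch compiles without the SDK
enum ZoomVideoSDKErrors {
    ZoomVideoSDKErrors_Success = 0,
    ZoomVideoSDKErrors_Wrong_Usage = 1
};
template <class T> class IVideoSDKVector;
struct VideoSourceCapability {
    unsigned int width = 0;
    unsigned int height = 0;
};

class IZoomVideoSDKVideoSender {
public:
    virtual ~IZoomVideoSDKVideoSender() = default;
    virtual ZoomVideoSDKErrors sendVideoFrame(char* yBuffer, char* uBuffer, char* vBuffer,
                                              int width, int height,
                                              int frameLength, int rotation) = 0;
};

class IZoomVideoSDKVideoSource {
public:
    virtual ~IZoomVideoSDKVideoSource() = default;
    virtual void onInitialize(IZoomVideoSDKVideoSender* sender,
                              IVideoSDKVector<VideoSourceCapability>* supportCapList,
                              VideoSourceCapability& suggestCap) = 0;
    virtual void onPropertyChange(IVideoSDKVector<VideoSourceCapability>* supportCapList,
                                  VideoSourceCapability suggestCap) = 0;
    virtual void onStartSend() = 0;
    virtual void onStopSend() = 0;
    virtual void onUninitialized() = 0;
};

// Hypothetical source that follows the suggested capability
class BlackFrameSource : public IZoomVideoSDKVideoSource {
public:
    void onInitialize(IZoomVideoSDKVideoSender* sender,
                      IVideoSDKVector<VideoSourceCapability>*,
                      VideoSourceCapability& suggestCap) override {
        sender_ = sender;
        cap_ = suggestCap;
    }
    void onPropertyChange(IVideoSDKVector<VideoSourceCapability>*,
                          VideoSourceCapability suggestCap) override {
        cap_ = suggestCap;
    }
    void onStartSend() override { sending_ = true; }
    void onStopSend() override { sending_ = false; }
    void onUninitialized() override {
        sending_ = false;
        sender_ = nullptr;
    }

    ZoomVideoSDKErrors sendFrame() {
        if (!sending_ || !sender_) return ZoomVideoSDKErrors_Wrong_Usage;
        const std::size_t ySize = std::size_t{cap_.width} * cap_.height;
        const std::size_t cSize = ySize / 4;
        // Neutral chroma (128) everywhere, then limited-range black luma (16)
        std::vector<char> frame(ySize + 2 * cSize, static_cast<char>(128));
        std::fill_n(frame.begin(), ySize, static_cast<char>(16));
        return sender_->sendVideoFrame(frame.data(), frame.data() + ySize,
                                       frame.data() + ySize + cSize,
                                       static_cast<int>(cap_.width),
                                       static_cast<int>(cap_.height),
                                       static_cast<int>(ySize), 0);
    }

private:
    IZoomVideoSDKVideoSender* sender_ = nullptr;
    VideoSourceCapability cap_;
    bool sending_ = false;
};
```

At 640x360 this layout yields 230400 luma bytes plus two 57600-byte chroma planes, 345600 bytes in total.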

### IZoomVideoSDKShareSource

```cpp
class IZoomVideoSDKShareSender;  // Forward declaration

class IZoomVideoSDKShareSource {
public:
    virtual void onShareSendStarted(IZoomVideoSDKShareSender* pSender) = 0;
    virtual void onShareSendStopped() = 0;
};

class IZoomVideoSDKShareSender {
public:
    virtual ZoomVideoSDKErrors sendShareFrame(char* frameBuffer,
                                             int width, int height,
                                             int frameLength) = 0;
    // Alternative with Y, U, V planes
    virtual ZoomVideoSDKErrors sendShareFrame(char* yBuffer, char* uBuffer, char* vBuffer,
                                             int width, int height,
                                             int frameLength,
                                             int rotation) = 0;
};
```

---

## Enumerations

### ZoomVideoSDKErrors

```cpp
enum ZoomVideoSDKErrors {
    ZoomVideoSDKErrors_Success = 0,
    ZoomVideoSDKErrors_Wrong_Usage = 1,
    ZoomVideoSDKErrors_Internal_Error = 2,
    ZoomVideoSDKErrors_Uninitialize = 3,
    ZoomVideoSDKErrors_Memory_Error = 4,
    ZoomVideoSDKErrors_Load_Module_Error = 5,
    ZoomVideoSDKErrors_UnLoad_Module_Error = 6,
    ZoomVideoSDKErrors_Invalid_Parameter = 7,
    ZoomVideoSDKErrors_Call_Too_Frequently = 8,
    ZoomVideoSDKErrors_No_Impl = 9,
    ZoomVideoSDKErrors_Dont_Support_Feature = 10,
    ZoomVideoSDKErrors_Unknown = 100,
    
    // Auth errors (1000+)
    ZoomVideoSDKErrors_Auth_Error = 1001,
    ZoomVideoSDKErrors_Auth_Empty_Key_or_Secret = 1002,
    ZoomVideoSDKErrors_Auth_Wrong_Key_or_Secret = 1003,
    ZoomVideoSDKErrors_Auth_DoesNot_Support_SDK = 1004,
    ZoomVideoSDKErrors_Auth_Disable_SDK = 1005,
    
    // Session errors (3000+)
    ZoomVideoSDKErrors_Session_Join_Failed = 3001,
    ZoomVideoSDKErrors_Session_No_Rights = 3002,
    ZoomVideoSDKErrors_Session_Already_In_Progress = 3003,
    ZoomVideoSDKErrors_Session_Dont_Support_SessionType = 3004,
    ZoomVideoSDKErrors_Session_Reconnecting = 3005,
    ZoomVideoSDKErrors_Session_Disconnecting = 3006,
    ZoomVideoSDKErrors_Session_Not_Started = 3007,
    ZoomVideoSDKErrors_Session_Need_Password = 3008,
    ZoomVideoSDKErrors_Session_Password_Wrong = 3009,
    ZoomVideoSDKErrors_Session_Remote_DB_Error = 3010,
    ZoomVideoSDKErrors_Session_Invalid_Param = 3011,
    
    // Audio errors (4000+)
    ZoomVideoSDKErrors_Session_Audio_Error = 4001,
    ZoomVideoSDKErrors_Session_Audio_No_Microphone = 4002,
    
    // Video errors (5000+)
    ZoomVideoSDKErrors_Session_Video_Error = 5001,
    ZoomVideoSDKErrors_Session_Video_Device_Error = 5002,
    
    // Share errors (6000+)
    ZoomVideoSDKErrors_Session_Share_Error = 6001,
    ZoomVideoSDKErrors_Session_Share_Module_Not_Ready = 6002,
    ZoomVideoSDKErrors_Session_Share_You_Are_Not_Sharing = 6003,
    ZoomVideoSDKErrors_Session_Share_Type_Is_Not_Support = 6004,
    ZoomVideoSDKErrors_Session_Share_Internal_Error = 6005,
    
    // Multi-stream video errors (7000+)
    ZoomVideoSDKErrors_Dont_Support_Multi_Stream_Video_User = 7001,
};
```
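
Switching on enumerator names rather than numeric ranges keeps error handling correct if the installed headers assign different values. A minimal sketch; the grouping is an assumed app policy inferred from the names, and `ErrorAction` and `ClassifyError` are hypothetical.

```cpp
// Trimmed stand-in so the sketch compiles without the SDK
enum ZoomVideoSDKErrors {
    ZoomVideoSDKErrors_Success = 0,
    ZoomVideoSDKErrors_Internal_Error = 2,
    ZoomVideoSDKErrors_Call_Too_Frequently = 8,
    ZoomVideoSDKErrors_Auth_Empty_Key_or_Secret = 1002,
    ZoomVideoSDKErrors_Auth_Wrong_Key_or_Secret = 1003,
    ZoomVideoSDKErrors_Session_Reconnecting = 3005,
    ZoomVideoSDKErrors_Session_Need_Password = 3008,
    ZoomVideoSDKErrors_Session_Password_Wrong = 3009
};

// Hypothetical app-level outcome for an SDK return code
enum class ErrorAction { None, RetryLater, AskForPassword, FixCredentials, Report };

// Assumed policy: adjust the groups to your app
ErrorAction ClassifyError(ZoomVideoSDKErrors err) {
    switch (err) {
    case ZoomVideoSDKErrors_Success:
        return ErrorAction::None;
    case ZoomVideoSDKErrors_Call_Too_Frequently:
    case ZoomVideoSDKErrors_Session_Reconnecting:
        return ErrorAction::RetryLater;
    case ZoomVideoSDKErrors_Session_Need_Password:
    case ZoomVideoSDKErrors_Session_Password_Wrong:
        return ErrorAction::AskForPassword;
    case ZoomVideoSDKErrors_Auth_Empty_Key_or_Secret:
    case ZoomVideoSDKErrors_Auth_Wrong_Key_or_Secret:
        return ErrorAction::FixCredentials;
    default:
        return ErrorAction::Report;  // Anything unlisted is surfaced, not retried
    }
}
```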

### Resolution Options

```cpp
enum ZoomVideoSDKResolution {
    ZoomVideoSDKResolution_90P,
    ZoomVideoSDKResolution_180P,
    ZoomVideoSDKResolution_360P,
    ZoomVideoSDKResolution_720P,
    ZoomVideoSDKResolution_1080P
};
```
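
The resolution value can give a rough I420 buffer size for preallocation. A minimal sketch, assuming 16:9 frames whose height matches the enumerator name; `FrameSize`, `NominalSize`, and `I420Bytes` are hypothetical.

```cpp
#include <cstddef>

// Stand-in so the sketch compiles without the SDK
enum ZoomVideoSDKResolution {
    ZoomVideoSDKResolution_90P,
    ZoomVideoSDKResolution_180P,
    ZoomVideoSDKResolution_360P,
    ZoomVideoSDKResolution_720P,
    ZoomVideoSDKResolution_1080P
};

struct FrameSize {
    std::size_t width;
    std::size_t height;
};

// Hypothetical helper: assumes a 16:9 aspect ratio
FrameSize NominalSize(ZoomVideoSDKResolution res) {
    switch (res) {
    case ZoomVideoSDKResolution_90P:   return {160, 90};
    case ZoomVideoSDKResolution_180P:  return {320, 180};
    case ZoomVideoSDKResolution_360P:  return {640, 360};
    case ZoomVideoSDKResolution_720P:  return {1280, 720};
    case ZoomVideoSDKResolution_1080P: return {1920, 1080};
    }
    return {0, 0};
}

// One full-size Y plane plus two half-width, half-height chroma planes
std::size_t I420Bytes(FrameSize size) {
    const std::size_t chroma = ((size.width + 1) / 2) * ((size.height + 1) / 2);
    return size.width * size.height + 2 * chroma;
}
```

Treat the result as an estimate and size each copy from `GetStreamWidth()`, `GetStreamHeight()`, and `GetBufferLen()` on the received frame.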

### Recording Status

```cpp
enum RecordingStatus {
    Recording_Start,
    Recording_Stop,
    Recording_Pause,
    Recording_Connecting,
    Recording_DiskFull
};
```

### Memory Mode

```cpp
enum ZoomVideoSDKRawDataMemoryMode {
    ZoomVideoSDKRawDataMemoryModeStack,
    ZoomVideoSDKRawDataMemoryModeHeap
};
```

### Session Leave Reason

```cpp
enum ZoomVideoSDKSessionLeaveReason {
    ZoomVideoSDKSessionLeaveReason_EndByHost,
    ZoomVideoSDKSessionLeaveReason_HostEndForAll,
    ZoomVideoSDKSessionLeaveReason_KickedByHost,
    ZoomVideoSDKSessionLeaveReason_Timeout,
    ZoomVideoSDKSessionLeaveReason_SessionIdleTimeout,
    ZoomVideoSDKSessionLeaveReason_Default
};
```

### Live Transcription Status

```cpp
enum ZoomVideoSDKLiveTranscriptionStatus {
    ZoomVideoSDKLiveTranscription_Status_Stop,
    ZoomVideoSDKLiveTranscription_Status_Start
};
```

### Network Status

```cpp
enum ZoomVideoSDKNetworkStatus {
    ZoomVideoSDKNetworkStatus_Good,
    ZoomVideoSDKNetworkStatus_Normal,
    ZoomVideoSDKNetworkStatus_Poor,
    ZoomVideoSDKNetworkStatus_Bad,
    ZoomVideoSDKNetworkStatus_Connecting
};
```
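
The status passed to `onUserVideoNetworkStatusChanged` can drive which resolution an app subscribes at. A minimal sketch; the status-to-resolution mapping is an assumed policy, not SDK behavior, and `PickResolution` is hypothetical.

```cpp
// Stand-ins so the sketch compiles without the SDK
enum ZoomVideoSDKNetworkStatus {
    ZoomVideoSDKNetworkStatus_Good,
    ZoomVideoSDKNetworkStatus_Normal,
    ZoomVideoSDKNetworkStatus_Poor,
    ZoomVideoSDKNetworkStatus_Bad,
    ZoomVideoSDKNetworkStatus_Connecting
};

enum ZoomVideoSDKResolution {
    ZoomVideoSDKResolution_90P,
    ZoomVideoSDKResolution_180P,
    ZoomVideoSDKResolution_360P,
    ZoomVideoSDKResolution_720P,
    ZoomVideoSDKResolution_1080P
};

// Hypothetical policy: lower the resolution as the network degrades
ZoomVideoSDKResolution PickResolution(ZoomVideoSDKNetworkStatus status,
                                      ZoomVideoSDKResolution current) {
    switch (status) {
    case ZoomVideoSDKNetworkStatus_Good:   return ZoomVideoSDKResolution_720P;
    case ZoomVideoSDKNetworkStatus_Normal: return ZoomVideoSDKResolution_360P;
    case ZoomVideoSDKNetworkStatus_Poor:   return ZoomVideoSDKResolution_180P;
    case ZoomVideoSDKNetworkStatus_Bad:    return ZoomVideoSDKResolution_90P;
    default:                               return current;  // Connecting: no change
    }
}
```

Resubscribing only when the returned value differs from `current` avoids redundant calls.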

---

## Essential Headers

```cpp
// Core headers
#include "zoom_video_sdk_api.h"                // CreateZoomVideoSDKObj, DestroyZoomVideoSDKObj
#include "zoom_video_sdk_interface.h"          // IZoomVideoSDK
#include "zoom_video_sdk_delegate_interface.h" // IZoomVideoSDKDelegate
#include "zoom_video_sdk_def.h"                // Structures, enums
#include "zoom_video_sdk_platform.h"           // Platform definitions
#include "zoom_sdk_raw_data_def.h"             // Raw data types

// Helper headers
#include "helpers/zoom_video_sdk_user_helper_interface.h"
#include "helpers/zoom_video_sdk_audio_helper_interface.h"
#include "helpers/zoom_video_sdk_video_helper_interface.h"
#include "helpers/zoom_video_sdk_share_helper_interface.h"
#include "helpers/zoom_video_sdk_chat_helper_interface.h"
#include "helpers/zoom_video_sdk_recording_helper_interface.h"
#include "helpers/zoom_video_sdk_livestream_helper_interface.h"
#include "helpers/zoom_video_sdk_livetranscription_helper_interface.h"
#include "helpers/zoom_video_sdk_cmd_channel_interface.h"
#include "helpers/zoom_video_sdk_phone_helper_interface.h"
#include "helpers/zoom_video_sdk_audio_send_rawdata_interface.h"
#include "helpers/zoom_video_sdk_video_source_helper_interface.h"

// Message interfaces
#include "zoom_video_sdk_chat_message_interface.h"
#include "zoom_video_sdk_session_info_interface.h"

// Namespace (only one of the two forms is needed)
using namespace ZOOM_VIDEO_SDK_NAMESPACE;
// Or use the macro instead:
// USING_ZOOM_VIDEO_SDK_NAMESPACE
```

---

## Additional Resources

- **Official Docs**: https://developers.zoom.us/docs/video-sdk/windows/
- **API Reference**: https://marketplacefront.zoom.us/sdk/custom/windows/
- **Sample Code**: https://github.com/zoom/videosdk-windows-rawdata-sample
- **Dev Forum**: https://devforum.zoom.us
- **C# .NET Sample**: https://github.com/zoom/videosdk-windows-dotnet-quickstart
