# Build Errors Guide

Common build errors when working with the Zoom Video SDK for Windows and how to fix them.

---

## Include Order (CRITICAL)

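Some SDK headers use types they do not include themselves (for example `uint32_t`), so they only compile when the right headers come first. **Include in this exact order**: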

```cpp
#include <windows.h>           // MUST be first
#include <cstdint>             // MUST be second (for uint32_t)

// Standard library
#include <iostream>
#include <string>
#include <vector>
#include <map>
#include <fstream>
#include <thread>

// SDK headers
#include "zoom_video_sdk_api.h"
#include "zoom_video_sdk_interface.h"
#include "zoom_video_sdk_delegate_interface.h"
#include "zoom_sdk_raw_data_def.h"    // For YUVRawDataI420
```
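
One way to avoid repeating this order in every source file is a single wrapper header. The following is a minimal sketch; the file name `sdk_includes.h`, its guard macro, and the `_WIN32` checks (which let the file also parse on non-Windows tooling) are assumptions, not part of the SDK.

```cpp
// sdk_includes.h (hypothetical name): the one place that fixes the include order.
#ifndef SDK_INCLUDES_H
#define SDK_INCLUDES_H

#ifdef _WIN32
#include <windows.h>   // first
#endif
#include <cstdint>     // second, so uint32_t is declared before any SDK header

#ifdef _WIN32
// SDK headers, only after their missing dependencies are in scope
#include "zoom_video_sdk_api.h"
#include "zoom_video_sdk_interface.h"
#include "zoom_video_sdk_delegate_interface.h"
#include "zoom_sdk_raw_data_def.h"
#endif

#endif  // SDK_INCLUDES_H
```

Source files then include the wrapper instead of the individual SDK headers, so a reordered include list in one `.cpp` file cannot reintroduce the error.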

---

## Error: 'uint32_t' is not a member of 'std'

### Symptom

```
error C2039: 'uint32_t': is not a member of 'std'
```

### Cause

SDK headers use `uint32_t` without including `<cstdint>`, the header that declares `std::uint32_t`.

### Fix

Add `#include <cstdint>` **before** SDK headers:

```cpp
#include <windows.h>
#include <cstdint>      // Add this!
#include "zoom_video_sdk_api.h"
```
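
The dependency can be reproduced without the SDK. In this minimal sketch, `FrameInfo` and `PixelCount` are hypothetical stand-ins for a header that names `std::uint32_t` but relies on the including file to have declared it.

```cpp
#include <cstdint>  // moving this below FrameInfo makes the file fail to compile

// Hypothetical stand-in for SDK header content that never includes <cstdint> itself.
struct FrameInfo {
    std::uint32_t width;
    std::uint32_t height;
};

// Hypothetical helper: total number of pixels in the frame.
std::uint32_t PixelCount(const FrameInfo& frame) {
    return frame.width * frame.height;
}
```

`#include` is textual substitution, so a header only sees declarations that appear above the point where it is included.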

---

## Error: 'YUVRawDataI420' undeclared identifier

### Symptom

```
error C2065: 'YUVRawDataI420': undeclared identifier
```

### Cause

The class is only forward-declared in some headers.

### Fix

Include the raw data definition header:

```cpp
#include "zoom_sdk_raw_data_def.h"
```
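
A minimal sketch of what a forward declaration does and does not allow. `RawFrame`, `HasFrame`, and `WidthOf` are hypothetical names standing in for `YUVRawDataI420` and your own code; they are not SDK APIs.

```cpp
// Forward declaration (hypothetical type): the name is known, its members are not.
class RawFrame;

// Passing or comparing a pointer needs only the forward declaration.
bool HasFrame(const RawFrame* frame) {
    return frame != nullptr;
}

// Calling frame->width() at this point would fail: RawFrame is still incomplete.

// Full definition, playing the role of the raw data definition header.
class RawFrame {
public:
    explicit RawFrame(int width) : width_(width) {}
    int width() const { return width_; }

private:
    int width_;
};

// Member access compiles once the definition is visible.
int WidthOf(const RawFrame* frame) {
    return frame->width();
}
```

This is why a callback that merely receives a frame pointer can compile, while the first line that reads from the frame fails.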

---

## Error: Cannot open include file 'json/json.h'

### Symptom

```
fatal error C1083: Cannot open include file: 'json/json.h': No such file or directory
```

### Cause

The jsoncpp library is not installed, or its headers are not on the include path.

### Fix

Install via vcpkg and configure include paths:

```powershell
# Install vcpkg
git clone https://github.com/Microsoft/vcpkg.git C:\vcpkg
cd C:\vcpkg
.\bootstrap-vcpkg.bat
.\vcpkg integrate install

# Install jsoncpp
.\vcpkg install jsoncpp:x64-windows
```

Then add to **Additional Include Directories**:
```
C:\vcpkg\packages\jsoncpp_x64-windows\include
```

---

## Error: unresolved external symbol 'CreateZoomVideoSDKObj'

### Symptom

```
error LNK2019: unresolved external symbol "CreateZoomVideoSDKObj"
```

### Cause

The SDK library (`sdk.lib`) is not linked, so the linker sees the declaration from the header but finds no definition.

### Fix

1. Add to **Additional Library Directories**:
   ```
   $(SolutionDir)SDK\lib
   ```

2. Add to **Additional Dependencies**:
   ```
   sdk.lib
   ```
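
As an alternative to step 2, MSVC can record the dependency in source with `#pragma comment(lib, ...)`. This minimal sketch also adds a compile-time architecture check, assuming you are using the x64 SDK package (as the x64 build settings in this guide suggest).

```cpp
// MSVC only: embeds a linker directive equivalent to listing sdk.lib as a dependency.
#ifdef _MSC_VER
#pragma comment(lib, "sdk.lib")
#endif

// Assumption: sdk.lib is the x64 build, so reject a 32-bit target at compile time.
static_assert(sizeof(void*) == 8, "Build for x64 to match the SDK library");
```

The pragma only names the library; step 1 is still required so the linker can locate the file.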

---

## Error: sdk.dll not found

### Symptom

```
The code execution cannot proceed because sdk.dll was not found.
```

### Cause

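The SDK DLLs are not in the output directory, so Windows cannot load `sdk.dll` when the executable starts. The build itself succeeds; this error appears at launch.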

### Fix

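Add a Post-Build Event that copies the DLLs (`/Y` overwrites without prompting, `/D` skips files that are already up to date):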

```cmd
xcopy /Y /D "$(SolutionDir)SDK\bin\*.*" "$(OutDir)"
```

Or manually copy all DLLs from `SDK\bin\` to your output directory.

---

## Error: Abstract class cannot be instantiated

### Symptom

```
error C2259: 'MyDelegate': cannot instantiate abstract class
```

### Cause

Your delegate class does not override every pure virtual method. A method whose signature differs from the interface does not count as an override.

### Fix

Implement ALL 80+ methods in `IZoomVideoSDKDelegate`; the notes printed after C2259 list the ones still missing. Even unused methods need empty implementations:

```cpp
class MyDelegate : public IZoomVideoSDKDelegate {
public:
    // Implement all methods, even if empty
    void onSessionJoin() override { /* your code */ }
    void onSessionLeave() override {}
    void onError(ZoomVideoSDKErrors, int) override {}
    void onUserJoin(IZoomVideoSDKUserHelper*, IVideoSDKVector<IZoomVideoSDKUser*>*) override {}
    // ... all 80+ methods
};
```

See [Delegate Methods](../references/delegate-methods.md) for the complete list.
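
If several classes need the delegate, a no-op base class keeps the empty overrides in one place. This is a minimal sketch of that pattern: `IDelegate`, `NoOpDelegate`, and `AppDelegate` are hypothetical, and the three-method interface is a simplified stand-in for `IZoomVideoSDKDelegate`, not its real signature list.

```cpp
#include <type_traits>

// Hypothetical, simplified stand-in for the SDK delegate interface.
class IDelegate {
public:
    virtual ~IDelegate() = default;
    virtual void onSessionJoin() = 0;
    virtual void onSessionLeave() = 0;
    virtual void onError(int code, int detail) = 0;
};

// Overrides every pure virtual method once, with an empty body.
class NoOpDelegate : public IDelegate {
public:
    void onSessionJoin() override {}
    void onSessionLeave() override {}
    void onError(int, int) override {}
};

// Application code overrides only the callbacks it cares about.
class AppDelegate : public NoOpDelegate {
public:
    void onSessionJoin() override { joined = true; }
    bool joined = false;
};

// Fails next to the base class if any pure virtual method is left unimplemented.
static_assert(!std::is_abstract<NoOpDelegate>::value,
              "NoOpDelegate is missing an override");
```

If an SDK update adds a pure virtual method, only the no-op base needs a new line, and `override` turns any signature mismatch into a compile error.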

---

## Error: 'IZoomVideoSDK' is undefined

### Symptom

```
error C2027: use of undefined type 'ZOOMVIDEOSDK_NAMESPACE::IZoomVideoSDK'
```

### Cause

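The type is forward-declared, but the header with its full definition is not included. A missing namespace causes a related failure: the unqualified name `IZoomVideoSDK` is not found at all.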

### Fix

```cpp
#include "zoom_video_sdk_interface.h"

// Use namespace
using namespace ZOOMVIDEOSDK_NAMESPACE;
// Or
USING_ZOOM_VIDEO_SDK_NAMESPACE
```
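
If you forward-declare the type in your own headers, the declaration must sit inside the same namespace as the definition. A minimal sketch, where `sdk_demo`, `Client`, `App`, and `ClientVersion` are hypothetical stand-ins for the SDK namespace, `IZoomVideoSDK`, and your code:

```cpp
#include <type_traits>

// Correct placement: inside the (hypothetical) namespace. A global
// "class Client;" would declare a different type that is never defined.
namespace sdk_demo {
class Client;
}

// A pointer member needs only the forward declaration.
struct App {
    sdk_demo::Client* client = nullptr;
};

// Full definition, playing the role of the interface header.
namespace sdk_demo {
class Client {
public:
    int version() const { return 1; }
};
}

// The using-directive makes the unqualified name resolve to the same type.
using namespace sdk_demo;
static_assert(std::is_same<Client, sdk_demo::Client>::value, "same type");

int ClientVersion(const App& app) {
    return app.client->version();
}
```

The `using` directive only affects name lookup; it never supplies a missing definition, so the include is still required.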

---

## Visual Studio Project Configuration

### Include Directories

**C/C++ → General → Additional Include Directories:**

```
$(SolutionDir)SDK\h
$(SolutionDir)SDK\h\helpers
C:\vcpkg\packages\jsoncpp_x64-windows\include
```

### Library Directories

**Linker → General → Additional Library Directories:**

```
$(SolutionDir)SDK\lib
C:\vcpkg\packages\jsoncpp_x64-windows\lib
```

### Additional Dependencies

**Linker → Input → Additional Dependencies:**

```
sdk.lib
jsoncpp.lib
```

### Post-Build Event

**Build Events → Post-Build Event → Command Line:**

```cmd
xcopy /Y /D "$(SolutionDir)SDK\bin\*.*" "$(OutDir)"
xcopy /Y /D "$(ProjectDir)config.json" "$(OutDir)"
```

### Runtime Library

**C/C++ → Code Generation → Runtime Library:**

- Debug: Multi-threaded Debug DLL (/MDd)
- Release: Multi-threaded DLL (/MD)
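
MSVC defines `_DLL` under /MD and /MDd, and `_DEBUG` under /MDd and /MTd, so the setting can be checked from source. A minimal sketch; `RuntimeFlag` and `ActiveRuntimeFlag` are hypothetical helpers, and it assumes `_DEBUG` is not defined by hand in a Release configuration.

```cpp
#include <string>

// Reject /MT and /MTd at compile time when building with MSVC.
#if defined(_MSC_VER) && !defined(_DLL)
#error "Set Runtime Library to /MD (Release) or /MDd (Debug)"
#endif

// Hypothetical helper: map the two macro states to the compiler switch name.
std::string RuntimeFlag(bool dllRuntime, bool debugRuntime) {
    std::string flag = dllRuntime ? "/MD" : "/MT";
    if (debugRuntime) {
        flag += 'd';
    }
    return flag;
}

// Hypothetical helper: report the switch implied by the current macros (meaningful on MSVC only).
std::string ActiveRuntimeFlag() {
    bool dllRuntime = false;
    bool debugRuntime = false;
#ifdef _DLL
    dllRuntime = true;
#endif
#ifdef _DEBUG
    debugRuntime = true;
#endif
    return RuntimeFlag(dllRuntime, debugRuntime);
}
```

Linking object files or static libraries built with different runtime settings can fail with LNK2038, so catching the wrong switch at compile time gives a clearer message.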

---

## MSBuild from Git Bash

When building from Git Bash, use this pattern:

```bash
MSYS_NO_PATHCONV=1 "/c/Program Files/Microsoft Visual Studio/2022/Community/MSBuild/Current/Bin/MSBuild.exe" \
    YourProject.vcxproj \
    /p:Configuration=Release \
    /p:Platform=x64 \
    /t:Build \
    /verbosity:minimal
```

**Key points:**
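- `MSYS_NO_PATHCONV=1` stops Git Bash from treating switches such as `/p:Configuration=Release` as POSIX paths and rewriting them
- Use the full, quoted path to `MSBuild.exe`, and adjust the edition folder (`Community`) to match your install
- Quote or escape any other paths that contain spaces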

---

## SDK Directory Structure

Expected structure (the `$(SolutionDir)SDK\...` paths assume the solution file is in this same folder):

```
YourProject/
├── SDK/
│   ├── bin/           # DLLs (copy to output)
│   │   ├── sdk.dll
│   │   └── *.dll      # Many other DLLs
│   ├── h/             # Headers
│   │   ├── zoom_video_sdk_api.h
│   │   ├── zoom_video_sdk_interface.h
│   │   ├── zoom_video_sdk_delegate_interface.h
│   │   ├── zoom_sdk_raw_data_def.h
│   │   └── helpers/
│   │       └── *.h
│   └── lib/           # Libraries
│       └── sdk.lib
├── YourProject.cpp
├── YourProject.vcxproj
└── config.json
```
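
The layout above can be verified before building. This minimal C++17 sketch checks only the entries the tree names explicitly; `MissingSdkFiles` is a hypothetical helper, not an SDK tool.

```cpp
#include <filesystem>
#include <string>
#include <vector>

// Hypothetical helper: required entries that do not exist under the project root.
std::vector<std::string> MissingSdkFiles(const std::filesystem::path& root) {
    // Forward slashes are accepted as separators on Windows as well.
    const std::vector<std::string> required = {
        "SDK/bin/sdk.dll",
        "SDK/h/zoom_video_sdk_api.h",
        "SDK/h/zoom_video_sdk_interface.h",
        "SDK/h/zoom_video_sdk_delegate_interface.h",
        "SDK/h/zoom_sdk_raw_data_def.h",
        "SDK/h/helpers",
        "SDK/lib/sdk.lib",
        "config.json",
    };

    std::vector<std::string> missing;
    for (const auto& relative : required) {
        if (!std::filesystem::exists(root / relative)) {
            missing.push_back(relative);
        }
    }
    return missing;
}
```

A missing entry under `SDK/h` points to a compile error, under `SDK/lib` to a link error, and under `SDK/bin` to a launch failure.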

---

## Related Documentation

- [Windows Reference](../references/windows-reference.md) - Full project setup
- [Delegate Methods](../references/delegate-methods.md) - All required callbacks
- [Common Issues](common-issues.md) - Runtime troubleshooting

---

**TL;DR**: Include `<windows.h>` first, then `<cstdint>`, then SDK headers. Link `sdk.lib`. Copy DLLs to output. Implement all 80+ delegate methods.
