# Common Issues

Quick diagnostic guide for common Zoom Video SDK issues on Windows.

---

## Quick Diagnostic Checklist

| Symptom | Likely Cause | Solution |
|---------|--------------|----------|
| Callbacks don't fire | Missing message loop | [Windows Message Loop](windows-message-loop.md) |
| Build errors | Wrong include order or missing headers | [Build Errors](build-errors.md) |
| Abstract class error | Missing delegate methods | [Delegate Methods](../references/delegate-methods.md) |
| Video subscribe fails | Subscribing before the user's video is on | Subscribe in `onUserVideoStatusChanged` |
| Error code 2 | Video not ready | Wait until `getVideoStatus().isOn` is `true` |
| Error code 8 | API called too frequently | Add `Sleep(200)` between calls |
| DLL not found | DLLs not copied | Copy the contents of SDK `bin\` to the output directory |

---

## Error Codes (ZoomVideoSDKErrors)

| Code | Name | Description | Solution |
|------|------|-------------|----------|
| 0 | Success | Operation succeeded | - |
| 1 | Wrong_Usage | API called incorrectly | Check API documentation |
| 2 | Internal_Error | SDK internal error | Often means video is not ready; wait until it is on |
| 3 | Uninitialize | SDK not initialized | Call `initialize()` first |
| 4 | Memory_Error | Memory allocation failed | Check system resources |
| 5 | Load_Module_Error | Failed to load DLL | Check DLLs are present |
| 6 | UnLoad_Module_Error | Failed to unload DLL | - |
| 7 | Invalid_Parameter | Bad parameter | Check for NULL pointers and invalid HWNDs |
| 8 | Call_Too_Frequently | API called too often | Add `Sleep(200)` between calls |
| 9 | No_Impl | Feature not implemented | - |
| 10 | Dont_Support_Feature | Feature not supported | Check SDK version |
| 100 | Unknown | Unknown error | Check logs |

### Auth Errors (1000+)

| Code | Name | Solution |
|------|------|----------|
| 1001 | Auth_Error | Check JWT token |
| 1002 | Auth_Empty_Key_or_Secret | Provide credentials |
| 1003 | Auth_Wrong_Key_or_Secret | Verify credentials |
| 1004 | Auth_DoesNot_Support_SDK | Check SDK version |
| 1005 | Auth_Disable_SDK | Contact Zoom support |

### Session Errors (3000+)

| Code | Name | Solution |
|------|------|----------|
| 3001 | Session_Join_Failed | Check session name/token |
| 3002 | Session_No_Rights | Check permissions |
| 3003 | Session_Already_In_Progress | Leave the current session first |
| 3005 | Session_Reconnecting | Wait for the reconnect to finish |
| 3008 | Session_Need_Password | Provide password |
| 3009 | Session_Password_Wrong | Check password |
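
A bare number in a log is hard to act on, so it can help to map codes to hints in one place. This is a minimal sketch: `DescribeError` is a hypothetical helper (not an SDK API), and it assumes the numeric values and ranges in the tables above match your SDK headers, which is worth confirming.

```cpp
#include <cassert>
#include <map>
#include <string>

// Hypothetical helper, not part of the SDK.
// Assumption: the numeric values below match your SDK version's enum.
std::string DescribeError(int code) {
    assert(code >= 0);  // every listed code is non-negative
    static const std::map<int, std::string> kHints = {
        {0, "Success"},
        {2, "Internal_Error: video may not be ready yet"},
        {3, "Uninitialize: call initialize() first"},
        {7, "Invalid_Parameter: check pointers and HWNDs"},
        {8, "Call_Too_Frequently: add a delay between calls"},
        {1001, "Auth_Error: check the JWT token"},
        {3001, "Session_Join_Failed: check session name/token"},
    };

    auto it = kHints.find(code);
    if (it != kHints.end()) {
        return it->second;
    }

    // No specific hint: report the range the code falls into.
    const std::string number = std::to_string(code);
    if (code >= 3000) return "Session error " + number;
    if (code >= 1000) return "Auth error " + number;
    return "SDK error " + number;
}
```

Call it from `onError` or after any API call, for example `DescribeError(static_cast<int>(err))`.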

---

## Subscribe Fail Reasons

When `onVideoCanvasSubscribeFail` fires, check the reason code it reports:

| Code | Reason | Solution |
|------|--------|----------|
| 0 | None | - |
| 1 | HasSubscribe1080POr720P | Already have HD subscription |
| 2 | HasSubscribeTwo720P | Max 2x 720p |
| 3 | HasSubscribeExceededLimit | Too many subscriptions |
| 4 | HasSubscribeTwoShare | Max 2 share subscriptions |
| 5 | HasSubscribeVideo1080POr720PAndOneShare | Combined limit |
| 6 | TooFrequentCall | Add `Sleep(200)` |
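
Only reason 6 is temporary; the other failure reasons are limits that a plain retry will hit again. One possible way to group them is sketched here. `Recovery` and `ChooseRecovery` are hypothetical names, and the mapping is an assumption inferred from the reason names rather than SDK-defined behavior.

```cpp
#include <cassert>

// Hypothetical recovery actions for a failed subscription.
enum class Recovery {
    None,                 // nothing to recover from
    RetryAfterDelay,      // rate limit: wait, then repeat the same call
    LowerResolution,      // HD limit: resubscribe below 720p
    ReleaseSubscription,  // count limit: unsubscribe from something first
    Investigate           // reason not in the table: log it
};

// Assumption: this grouping is inferred from the reason names.
Recovery ChooseRecovery(int reason) {
    assert(reason >= 0);
    switch (reason) {
        case 0:
            return Recovery::None;
        case 1:
        case 2:
        case 5:
            return Recovery::LowerResolution;
        case 3:
        case 4:
            return Recovery::ReleaseSubscription;
        case 6:
            return Recovery::RetryAfterDelay;
        default:
            return Recovery::Investigate;
    }
}
```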

---

## Common Issues by Category

### Session Issues

#### "joinSession returns success but onSessionJoin never fires"

**Cause**: Missing Windows message loop

**Fix**:
```cpp
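#include <windows.h>

bool done = false;  // Set to true when the app should exit
while (!done) {
    MSG msg;
    // Drain all pending messages so SDK callbacks are delivered
    while (PeekMessage(&msg, NULL, 0, 0, PM_REMOVE)) {
        if (msg.message == WM_QUIT) done = true;
        TranslateMessage(&msg);
        DispatchMessage(&msg);
    }
    Sleep(10);  // Avoid spinning the CPU while idle
}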
```

#### "Session join fails with error 3001"

**Cause**: Invalid JWT token or session name

**Fix**:
1. Verify that the JWT token is valid and not expired
2. Check that the session name matches the one in the token
3. Ensure the token has the correct role (host/attendee)
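
The first two checks can be done locally by decoding the token payload. This is a debugging sketch only: it does not verify the signature, and the flat string search is not a real JSON parser. All function names are hypothetical; `exp` is the standard JWT expiry claim, while `tpc` as the session-name claim is an assumption to confirm against your token generator.

```cpp
#include <cassert>
#include <cstdlib>
#include <string>

// Decodes base64url text, stopping at padding or any unknown character.
std::string Base64UrlDecode(const std::string& in) {
    static const std::string kAlphabet =
        "ABCDEFGHIJKLMNOPQRSTUVWXYZabcdefghijklmnopqrstuvwxyz0123456789-_";
    std::string out;
    unsigned buffer = 0;
    int bits = 0;
    for (char c : in) {
        const std::size_t value = kAlphabet.find(c);
        if (value == std::string::npos) break;
        buffer = (buffer << 6) | static_cast<unsigned>(value);
        bits += 6;
        if (bits >= 8) {
            bits -= 8;
            out.push_back(static_cast<char>((buffer >> bits) & 0xFF));
        }
    }
    return out;
}

// Returns the decoded middle part of header.payload.signature, or "".
std::string JwtPayload(const std::string& token) {
    const std::size_t first = token.find('.');
    if (first == std::string::npos) return "";
    const std::size_t second = token.find('.', first + 1);
    if (second == std::string::npos) return "";
    return Base64UrlDecode(token.substr(first + 1, second - first - 1));
}

// Reads a claim from flat JSON without escapes; returns "" if absent.
std::string ReadClaim(const std::string& json, const std::string& key) {
    assert(!key.empty());
    const std::string needle = "\"" + key + "\":";
    std::size_t pos = json.find(needle);
    if (pos == std::string::npos) return "";
    pos = json.find_first_not_of(' ', pos + needle.size());
    if (pos == std::string::npos) return "";
    if (json[pos] == '"') {
        return json.substr(pos + 1, json.find('"', pos + 1) - pos - 1);
    }
    return json.substr(pos, json.find_first_of(",}", pos) - pos);
}

// Treats a missing exp claim as expired; now is Unix time in seconds.
bool IsExpired(const std::string& token, long long now) {
    const std::string exp = ReadClaim(JwtPayload(token), "exp");
    return exp.empty() || std::strtoll(exp.c_str(), nullptr, 10) <= now;
}

// Assumption: the session name is stored in the "tpc" claim.
bool SessionMatches(const std::string& token, const std::string& name) {
    return ReadClaim(JwtPayload(token), "tpc") == name;
}
```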

---

### Video Issues

#### "subscribeWithView returns error 2"

**Cause**: The user's video was not on yet when the subscription was requested

**Fix**: Subscribe in `onUserVideoStatusChanged`, not `onUserJoin`:

```cpp
void onUserVideoStatusChanged(..., userList) override {
    for (auto user : userList) {
        if (user->GetVideoPipe()->getVideoStatus().isOn) {
            user->GetVideoCanvas()->subscribeWithView(hwnd, ...);
        }
    }
}
```
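
Assuming this callback can fire more than once for the same user, it may be worth remembering who is already subscribed so the call is not repeated. A minimal sketch: `VideoSubscriptions` and the string `userId` are hypothetical, and the two callbacks stand in for your own subscribe and unsubscribe code.

```cpp
#include <cassert>
#include <functional>
#include <set>
#include <string>

// Hypothetical tracker, not part of the SDK.
class VideoSubscriptions {
public:
    // subscribe returns true on success; unsubscribe releases the view.
    void OnVideoStatus(const std::string& userId, bool isOn,
                       const std::function<bool()>& subscribe,
                       const std::function<void()>& unsubscribe) {
        assert(!userId.empty());
        const bool active = IsSubscribed(userId);
        if (isOn && !active) {
            // Record the user only on success, so a later event retries.
            if (subscribe()) active_.insert(userId);
        } else if (!isOn && active) {
            unsubscribe();
            active_.erase(userId);
        }
    }

    bool IsSubscribed(const std::string& userId) const {
        return active_.count(userId) > 0;
    }

private:
    std::set<std::string> active_;
};
```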

#### "Video shows black screen"

**Causes**:
1. Camera not started
2. Wrong HWND
3. Subscription failed silently

**Fixes**:
```cpp
#include <windows.h>
#include <iostream>

// 1. Start your camera
sdk->getVideoHelper()->startVideo();

// 2. Verify the HWND is valid and visible
HWND hwnd = CreateWindow(...);
if (!IsWindow(hwnd)) {
    std::cout << "Invalid HWND" << std::endl;
}
ShowWindow(hwnd, SW_SHOW);

// 3. Check the subscribe return value instead of ignoring it
ZoomVideoSDKErrors err = canvas->subscribeWithView(hwnd, ...);
if (err != ZoomVideoSDKErrors_Success) {
    std::cout << "Subscribe failed: " << err << std::endl;
}
```

#### "onVideoCanvasSubscribeFail fires with reason 6"

**Cause**: Calling `subscribeWithView` too frequently

**Fix**: Add a delay between subscribe calls:
```cpp
canvas->subscribeWithView(hwnd1, ...);
Sleep(200);  // Add delay
canvas->subscribeWithView(hwnd2, ...);
```
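
With many participants, a fixed sleep before every call wastes time when the previous call was long ago. A small throttle that waits only for the remaining gap is one alternative. This is a sketch: `CallThrottle` is a hypothetical class, and it assumes the 200 ms gap used above is sufficient.

```cpp
#include <cassert>
#include <chrono>
#include <thread>

// Hypothetical helper that enforces a minimum gap between calls.
class CallThrottle {
public:
    using Clock = std::chrono::steady_clock;
    using Ms = std::chrono::milliseconds;

    explicit CallThrottle(Ms gap) : gap_(gap) { assert(gap.count() >= 0); }

    // Time still to wait before the next call is allowed.
    Ms Remaining(Clock::time_point now) const {
        if (!hasLast_) return Ms(0);
        const Ms elapsed = std::chrono::duration_cast<Ms>(now - last_);
        return elapsed >= gap_ ? Ms(0) : gap_ - elapsed;
    }

    // Records the moment a call was made.
    void Mark(Clock::time_point now) {
        last_ = now;
        hasLast_ = true;
    }

    // Sleeps for the remaining gap, then runs fn and returns its result.
    template <typename Fn>
    auto Run(Fn fn) -> decltype(fn()) {
        std::this_thread::sleep_for(Remaining(Clock::now()));
        Mark(Clock::now());
        return fn();
    }

private:
    Ms gap_;
    Clock::time_point last_;
    bool hasLast_ = false;
};
```

Construct one instance with `CallThrottle::Ms(200)` and wrap each subscribe call in `Run`. Like `Sleep`, it blocks the calling thread, so messages on that thread are not dispatched during the wait.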

---

### Audio Issues

#### "No audio after joining"

**Cause**: Audio not connected

**Fix**: Connect audio in `onSessionJoin`:
```cpp
void onSessionJoin() override {
    sdk->getAudioHelper()->startAudio();
}
```

Also set `audioOption.connect = false` on the session context before joining:
```cpp
context.audioOption.connect = false;  // Audio is connected later, in onSessionJoin
```

#### "Cannot mute/unmute"

**Cause**: Trying to control audio before it is connected

**Fix**: Wait until audio is connected:
```cpp
void onUserAudioStatusChanged(...) override {
    if (user->getAudioStatus().isAudioConnected) {
        // Now safe to mute/unmute
    }
}
```
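
If the user clicks mute before audio connects, the request can be stored and applied once the status callback reports a connection. A minimal sketch: `MuteGate` is a hypothetical class, and `apply` stands in for your own mute/unmute call.

```cpp
#include <cassert>
#include <functional>
#include <utility>

// Hypothetical helper that defers mute requests until audio is connected.
class MuteGate {
public:
    explicit MuteGate(std::function<void(bool)> apply)
        : apply_(std::move(apply)) {
        assert(apply_);
    }

    // Applies the request now if connected; otherwise keeps the latest one.
    void RequestMute(bool mute) {
        if (connected_) {
            apply_(mute);
        } else {
            pending_ = mute;
            hasPending_ = true;
        }
    }

    // Call from the audio status callback with the current connection state.
    void OnAudioStatus(bool connected) {
        connected_ = connected;
        if (connected_ && hasPending_) {
            hasPending_ = false;
            apply_(pending_);
        }
    }

private:
    std::function<void(bool)> apply_;
    bool connected_ = false;
    bool pending_ = false;
    bool hasPending_ = false;
};
```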

---

### Build Issues

#### "Cannot instantiate abstract class"

**Cause**: Not all delegate methods are implemented

**Fix**: Implement all 80+ methods (empty bodies are enough for callbacks you don't use):
```cpp
class MyDelegate : public IZoomVideoSDKDelegate {
public:
    void onSessionJoin() override { }
    void onSessionLeave() override { }
    void onError(ZoomVideoSDKErrors, int) override { }
    // ... all 80+ methods
};
```

See [Delegate Methods](../references/delegate-methods.md).
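
A class stays abstract while even one pure virtual method lacks an override, and `std::is_abstract` can report that next to the class definition. The sketch below uses `IDemoDelegate`, a hypothetical two-method stand-in for `IZoomVideoSDKDelegate`.

```cpp
#include <type_traits>

// Hypothetical stand-in for the SDK delegate interface.
struct IDemoDelegate {
    virtual ~IDemoDelegate() = default;
    virtual void onSessionJoin() = 0;
    virtual void onSessionLeave() = 0;
};

// Overrides only one method, so it cannot be instantiated.
struct PartialDelegate : IDemoDelegate {
    void onSessionJoin() override {}
};

// Overrides every pure virtual method; empty bodies are sufficient.
struct CompleteDelegate : IDemoDelegate {
    void onSessionJoin() override {}
    void onSessionLeave() override {}
};

static_assert(std::is_abstract<PartialDelegate>::value,
              "onSessionLeave is still pure virtual");
static_assert(!std::is_abstract<CompleteDelegate>::value,
              "a delegate method is missing an override");
```

Placing the second `static_assert` under your own delegate turns a missing override into a compile error at the class rather than at the point of construction.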

#### "Unresolved external symbol"

**Cause**: `sdk.lib` is not linked

**Fix**: Add these values to the project's linker settings:
- Additional Library Directories: `$(SolutionDir)SDK\lib`
- Additional Dependencies: `sdk.lib`

---

### Runtime Issues

#### "DLL not found"

**Cause**: The SDK DLLs are not in the executable's directory

**Fix**: Copy all DLLs from `SDK\bin\` to the output directory.

To automate the copy, add a Post-Build Event:
```cmd
xcopy /Y /D "$(SolutionDir)SDK\bin\*.*" "$(OutDir)"
```
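
To see which files the copy missed, compare the two directories. This C++17 sketch uses the hypothetical helpers `MissingDlls` and `CheckDlls`, and assumes the DLLs sit directly in `SDK\bin\` (subdirectories are not scanned).

```cpp
#include <algorithm>
#include <cassert>
#include <cctype>
#include <cstdio>
#include <filesystem>
#include <string>
#include <vector>

namespace fs = std::filesystem;

// Hypothetical helper: DLL names present in sdkBin but absent from outDir.
// Assumption: only the top level of sdkBin matters.
std::vector<std::string> MissingDlls(const fs::path& sdkBin, const fs::path& outDir) {
    assert(fs::is_directory(sdkBin));
    std::vector<std::string> missing;
    for (const auto& entry : fs::directory_iterator(sdkBin)) {
        if (!entry.is_regular_file()) continue;
        // Lowercase the extension so ".DLL" also matches.
        std::string ext = entry.path().extension().string();
        std::transform(ext.begin(), ext.end(), ext.begin(),
                       [](unsigned char c) { return static_cast<char>(std::tolower(c)); });
        if (ext == ".dll" && !fs::exists(outDir / entry.path().filename())) {
            missing.push_back(entry.path().filename().string());
        }
    }
    std::sort(missing.begin(), missing.end());
    return missing;
}

// Prints each missing DLL and returns true when none are missing.
bool CheckDlls(const fs::path& sdkBin, const fs::path& outDir) {
    const std::vector<std::string> missing = MissingDlls(sdkBin, outDir);
    for (const std::string& name : missing) {
        std::fprintf(stderr, "Missing DLL: %s\n", name.c_str());
    }
    return missing.empty();
}
```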

#### "Application crashes on exit"

**Cause**: Incorrect cleanup order

**Fix**: Clean up in this order:
```cpp
void Cleanup() {
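    // 1. Leave the session first (false = leave without ending it for others)
    if (sdk->isInSession()) {
        sdk->leaveSession(false);
    }

    // 2. If step 1 left a session, wait for the onSessionLeave callback
    //    (keep processing messages while waiting, or it never arrives)

    // 3. Clean up the SDK
    sdk->cleanup();

    // 4. Destroy the SDK object; do not use sdk after this call
    DestroyZoomVideoSDKObj();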
}
```
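
Step 2 amounts to pumping messages until a flag is set, with a timeout so shutdown cannot hang. One way to sketch it: `PumpUntil` is a hypothetical helper, `pump` is assumed to be your `PeekMessage` loop, and `done` is assumed to read a flag that your `onSessionLeave` override sets.

```cpp
#include <cassert>
#include <chrono>
#include <functional>
#include <thread>

// Hypothetical helper: calls pump() until done() is true or time runs out.
// Assumption: pump drains the message queue of the thread that owns the SDK.
// Returns true if done() became true, false on timeout.
bool PumpUntil(const std::function<bool()>& done,
               const std::function<void()>& pump,
               std::chrono::milliseconds timeout) {
    assert(done && pump);
    const auto deadline = std::chrono::steady_clock::now() + timeout;
    while (!done()) {
        if (std::chrono::steady_clock::now() >= deadline) {
            return false;
        }
        pump();
        // Short pause to avoid spinning the CPU between checks.
        std::this_thread::sleep_for(std::chrono::milliseconds(10));
    }
    return true;
}
```

Call it between `leaveSession(false)` and `cleanup()`, and log a warning if it returns `false`.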

---

## Logging

To enable SDK logging for debugging, set these fields on the init parameters before calling `initialize()`:

```cpp
ZoomVideoSDKInitParams params;
params.enableLog = true;
params.logFilePrefix = L"zoom_video_sdk";
```

Logs are written to: `%APPDATA%\ZoomVideoSDK\logs\`

---

## Related Documentation

- [Windows Message Loop](windows-message-loop.md) - Callback issues
- [Build Errors](build-errors.md) - Compile/link errors
- [Delegate Methods](../references/delegate-methods.md) - Required callbacks
- [Video Rendering](../examples/video-rendering.md) - Video subscription
- [API Reference](../references/windows-reference.md) - Error codes

---

**Quick fixes:**
1. Callbacks don't fire → Add message loop
2. Error 2 → Subscribe in `onUserVideoStatusChanged`
3. Error 8 → Add `Sleep(200)` between calls
4. Abstract class → Implement all 80+ delegate methods
