# Windows Message Loop

## The #1 Cause of "Callbacks Don't Fire"

If your SDK callbacks (`onSessionJoin`, `onUserJoin`, etc.) aren't firing, you're almost certainly missing the Windows message loop.

```
┌─────────────────────────────────────────────────────────────────┐
│  SYMPTOM                        │  CAUSE                        │
├─────────────────────────────────────────────────────────────────┤
│  joinSession() returns success  │                               │
│  but onSessionJoin() never      │  Missing Windows message loop │
│  fires                          │                               │
└─────────────────────────────────────────────────────────────────┘
```

---

## Why It's Required

The Zoom Video SDK uses **Windows messaging** to dispatch callbacks. When an event occurs (user joins, video starts, etc.), the SDK posts a message to your thread's message queue. If you never process those messages, the callbacks never fire.

```
SDK Event Occurs
      ↓
SDK posts message to your thread's queue
      ↓
Your message loop calls PeekMessage/GetMessage
      ↓
Message is dispatched
      ↓
Your callback fires
```

**Without the message loop, step 3 never happens.**
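
To see why posting alone isn't enough, here is a minimal model of that flow in standard C++. It is a simplified stand-in, not the SDK's or Windows' actual internals: `FakeMessageQueue` and `JoinCallbackFires` are hypothetical names, and a queued `std::function` takes the place of a real window message.

```cpp
#include <cstddef>
#include <deque>
#include <functional>
#include <utility>

// Hypothetical stand-in for a thread's message queue (not an SDK or Win32 type).
class FakeMessageQueue {
public:
    // Plays the role of the SDK posting a message: store it, don't run it.
    void Post(std::function<void()> callback) {
        pending_.push_back(std::move(callback));
    }

    // Plays the role of PeekMessage + DispatchMessage: drain the queue and
    // run each callback. Returns how many callbacks were dispatched.
    std::size_t Pump() {
        std::size_t dispatched = 0;
        while (!pending_.empty()) {
            std::function<void()> callback = std::move(pending_.front());
            pending_.pop_front();
            callback();
            ++dispatched;
        }
        return dispatched;
    }

private:
    std::deque<std::function<void()>> pending_;
};

// Hypothetical helper: posts a "joined" event, optionally pumps the queue,
// and reports whether the callback ran.
bool JoinCallbackFires(bool pumpMessages) {
    FakeMessageQueue queue;
    bool joined = false;
    queue.Post([&joined] { joined = true; });  // The event has happened
    if (pumpMessages) {
        queue.Pump();                          // Only now does the callback run
    }
    return joined;
}
```

`JoinCallbackFires(false)` returns `false` even though the event was posted, which is the same symptom as a successful `joinSession()` with no `onSessionJoin()`.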

---

## The Fix

### Console Application (No GUI)

```cpp
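#include <windows.h>
#include "zoom_video_sdk_api.h"
#include "zoom_video_sdk_interface.h"
#include "zoom_video_sdk_delegate_interface.h"

USING_ZOOM_VIDEO_SDK_NAMESPACE

// MyDelegate is your own IZoomVideoSDKDelegate implementation (not shown)

int main() {
    // Initialize SDK
    IZoomVideoSDK* sdk = CreateZoomVideoSDKObj();
    ZoomVideoSDKInitParams params;
    params.domain = L"https://zoom.us";
    sdk->initialize(params);
    
    // Register the delegate BEFORE joining
    sdk->addListener(new MyDelegate());
    
    ZoomVideoSDKSessionContext context;
    context.sessionName = L"test";
    context.userName = L"Bot";
    context.token = L"your-jwt";
    sdk->joinSession(context);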
    
    // ═══════════════════════════════════════════════════════════════
    // CRITICAL: Windows message loop
    // ═══════════════════════════════════════════════════════════════
    bool running = true;
    while (running) {
        MSG msg;
        while (PeekMessage(&msg, NULL, 0, 0, PM_REMOVE)) {
            if (msg.message == WM_QUIT) {
                running = false;
                break;
            }
            TranslateMessage(&msg);
            DispatchMessage(&msg);
        }
        
        // Small sleep to avoid 100% CPU
        Sleep(10);
    }
    
    // Cleanup
    sdk->leaveSession(false);
    sdk->cleanup();
    
    return 0;
}
```
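
Nothing in this code posts `WM_QUIT`, and by default Ctrl+C ends a console process without reaching the cleanup calls. One possible way to leave the loop cleanly is a standard `SIGINT` handler that only sets a flag. This is a minimal sketch, assuming Ctrl+C is how you stop the app; `g_stopRequested`, `OnInterrupt`, and `InstallInterruptHandler` are hypothetical names.

```cpp
#include <atomic>
#include <csignal>

// The handler may interrupt the loop or run on another thread,
// so the flag has to be a lock-free atomic.
static_assert(ATOMIC_BOOL_LOCK_FREE == 2, "atomic<bool> must be lock-free");

// Hypothetical flag checked by the message loop.
std::atomic<bool> g_stopRequested{false};

// Hypothetical handler: only set the flag, never call SDK methods here.
extern "C" void OnInterrupt(int) {
    g_stopRequested.store(true);
}

// Hypothetical helper: returns false if the handler could not be installed.
bool InstallInterruptHandler() {
    return std::signal(SIGINT, OnInterrupt) != SIG_ERR;
}
```

Call `InstallInterruptHandler()` before the loop and change the outer condition to `while (running && !g_stopRequested)`. That way `leaveSession()` and `cleanup()` still run on the thread that called `joinSession()`.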

### GUI Application (WinMain)

GUI applications using standard WinMain already have a message loop, but make sure it's running:

```cpp
int WINAPI WinMain(HINSTANCE hInstance, HINSTANCE hPrevInstance, 
                   LPSTR lpCmdLine, int nCmdShow) {
    // Create window, initialize SDK, etc.
    
    // Standard message loop
    MSG msg;
    while (GetMessage(&msg, NULL, 0, 0)) {
        TranslateMessage(&msg);
        DispatchMessage(&msg);
    }
    
    return (int)msg.wParam;
}
```

---

## Common Mistakes

### Mistake 1: No Message Loop At All

```cpp
// WRONG - callbacks will never fire
int main() {
    sdk->joinSession(context);
    
    // Waiting forever, but callbacks never fire
    while (!g_joined) {
        Sleep(100);  // No message processing!
    }
}
```
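
**Fix**: Keep processing messages while you wait. A minimal sketch of such a wait, assuming a 10 ms poll interval and a timeout suit your app; `PumpPendingMessages` and `PumpUntil` are hypothetical helpers, not SDK functions.

```cpp
#include <chrono>
#include <thread>

#ifdef _WIN32
#include <windows.h>

// Hypothetical helper: dispatch everything queued for the calling thread.
inline void PumpPendingMessages() {
    MSG msg;
    while (PeekMessage(&msg, NULL, 0, 0, PM_REMOVE)) {
        if (msg.message == WM_QUIT) {
            // Re-post so the application's main loop still sees the quit request
            PostQuitMessage(static_cast<int>(msg.wParam));
            break;
        }
        TranslateMessage(&msg);
        DispatchMessage(&msg);
    }
}
#endif

// Hypothetical helper: pump until done() is true or the timeout expires.
// Returns true if done() became true, false on timeout.
template <typename Pump, typename Done>
bool PumpUntil(Pump pump, Done done, std::chrono::milliseconds timeout) {
    const auto deadline = std::chrono::steady_clock::now() + timeout;
    for (;;) {
        pump();  // Callbacks get their chance to fire here
        if (done()) {
            return true;
        }
        if (std::chrono::steady_clock::now() >= deadline) {
            return false;
        }
        // Assumed poll interval; avoids spinning at 100% CPU
        std::this_thread::sleep_for(std::chrono::milliseconds(10));
    }
}
```

The wait then becomes `PumpUntil(PumpPendingMessages, [] { return g_joined; }, std::chrono::seconds(30))`. The timeout (30 seconds here is arbitrary) turns a failed join into a `false` return instead of a hang.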

### Mistake 2: Message Loop in Wrong Thread

```cpp
// WRONG - SDK callbacks are tied to the thread that called joinSession
void WorkerThread() {
    sdk->joinSession(context);  // Callbacks tied to this thread
}

int main() {
    std::thread worker(WorkerThread);
    
    // Message loop on main thread won't help worker thread's callbacks
    MSG msg;
    while (GetMessage(&msg, NULL, 0, 0)) {
        TranslateMessage(&msg);
        DispatchMessage(&msg);
    }
}
```

**Fix**: Run the message loop on the same thread that calls the SDK methods.
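
If the SDK has to live off the main thread, one option is to give a single worker thread the whole lifecycle: join, pump, leave. A minimal sketch, assuming a polling loop is acceptable; `SdkThread` and its `start`, `pump`, and `shutdown` parameters are hypothetical, and you supply the actual SDK and `PeekMessage` calls through them.

```cpp
#include <atomic>
#include <chrono>
#include <functional>
#include <thread>

// Hypothetical wrapper: all three steps run on the same worker thread.
class SdkThread {
public:
    SdkThread(std::function<void()> start,     // e.g. initialize + joinSession
              std::function<void()> pump,      // e.g. drain with PeekMessage
              std::function<void()> shutdown)  // e.g. leaveSession + cleanup
        : thread_([this, start, pump, shutdown] {
              start();
              while (!stop_.load()) {
                  pump();
                  // Assumed poll interval; avoids spinning at 100% CPU
                  std::this_thread::sleep_for(std::chrono::milliseconds(10));
              }
              shutdown();
          }) {}

    // Ask the loop to stop, then wait for shutdown() to finish.
    ~SdkThread() {
        stop_.store(true);
        thread_.join();
    }

    SdkThread(const SdkThread&) = delete;
    SdkThread& operator=(const SdkThread&) = delete;

private:
    // Declared before thread_ so it is initialized before the thread starts.
    std::atomic<bool> stop_{false};
    std::thread thread_;
};
```

Callbacks then arrive on the worker thread, so any state they share with the main thread needs an atomic or a mutex.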

### Mistake 3: Blocking the Message Loop

```cpp
// WRONG - blocking call prevents message processing
void onSessionJoin() override {
    // This blocks the message loop!
    std::this_thread::sleep_for(std::chrono::seconds(10));
    
    // Or this:
    while (waiting) { }  // Busy-wait: no messages are dispatched while this spins
}
```

**Fix**: Keep callbacks fast. Callbacks run inside the message loop, so move long operations to a worker thread and return immediately.
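
One way to do that is a small job queue that the callback hands work to. This is a minimal sketch using only the standard library; `BackgroundWorker` and `Submit` are hypothetical names, not part of the SDK.

```cpp
#include <condition_variable>
#include <deque>
#include <functional>
#include <mutex>
#include <thread>
#include <utility>

// Hypothetical helper: runs submitted jobs in order on one background thread.
class BackgroundWorker {
public:
    BackgroundWorker() : thread_([this] { Run(); }) {}

    // Finishes any queued jobs, then joins the thread.
    ~BackgroundWorker() {
        {
            std::lock_guard<std::mutex> lock(mutex_);
            stopping_ = true;
        }
        wake_.notify_one();
        thread_.join();
    }

    // Only enqueues the job, so it is cheap enough to call from a callback.
    void Submit(std::function<void()> job) {
        {
            std::lock_guard<std::mutex> lock(mutex_);
            jobs_.push_back(std::move(job));
        }
        wake_.notify_one();
    }

private:
    void Run() {
        for (;;) {
            std::function<void()> job;
            {
                std::unique_lock<std::mutex> lock(mutex_);
                wake_.wait(lock, [this] { return stopping_ || !jobs_.empty(); });
                if (jobs_.empty()) {
                    return;  // Stopping and nothing left to do
                }
                job = std::move(jobs_.front());
                jobs_.pop_front();
            }
            job();  // Run outside the lock so Submit() never waits on slow work
        }
    }

    std::mutex mutex_;
    std::condition_variable wake_;
    std::deque<std::function<void()>> jobs_;
    bool stopping_ = false;
    std::thread thread_;  // Declared last so the members above exist first
};
```

With a `BackgroundWorker` as a member of your delegate, `onSessionJoin()` calls `Submit()` with the slow work and returns. Keep SDK calls out of the submitted jobs so they stay on the thread that runs the message loop.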

---

## Diagnostic Checklist

If callbacks aren't firing:

1. **Is there a message loop?**
   - Look for `PeekMessage` or `GetMessage` in your code
   - Must be on the same thread that calls `joinSession()`

2. **Is the message loop running?**
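   - Add logging inside the loop: `std::cout << "Processing messages..." << std::endl;`
   - A polling `PeekMessage` loop should print continuously; a `GetMessage` loop blocks, so it prints only when a message arrives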

3. **Is the delegate registered?**
   - `sdk->addListener(delegate)` must be called BEFORE `joinSession()`

4. **Are all delegate methods implemented?**
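   - Missing pure virtual methods = compile error
   - Wrong signature = your method doesn't override the SDK's, so it's never called; mark every callback `override` so the compiler catches the mismatch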

5. **Is the SDK initialized?**
   - Check that `initialize()` returns `ZoomVideoSDKErrors_Success`
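
Checks 1 and 2 can be combined into a small debugging aid that logs a heartbeat and flags a loop running on the wrong thread. A minimal sketch; `LoopDiagnostics` and its methods are hypothetical, and the interval of 100 iterations is an arbitrary choice.

```cpp
#include <atomic>
#include <ostream>
#include <thread>

// Hypothetical debugging aid, not an SDK type.
class LoopDiagnostics {
public:
    // Call immediately before joinSession().
    void RecordJoinThread() {
        joinThread_.store(std::this_thread::get_id());
    }

    // Call once per message loop iteration, from the loop's thread.
    // Returns false if this thread is not the one recorded above
    // (or if RecordJoinThread() has not been called yet).
    bool OnLoopIteration(std::ostream& log) {
        const bool sameThread =
            joinThread_.load() == std::this_thread::get_id();
        // Assumed interval: log the first iteration and every 100th after it
        if (iterations_++ % 100 == 0) {
            log << "Processing messages... ("
                << (sameThread ? "join thread" : "WRONG THREAD") << ")"
                << std::endl;
        }
        return sameThread;
    }

private:
    // Atomic because the join and the loop may be on different threads.
    std::atomic<std::thread::id> joinThread_{std::thread::id()};
    unsigned long long iterations_ = 0;
};
```

No output at all points to Mistake 1, `WRONG THREAD` points to Mistake 2, and output from a polling loop that stops partway points to Mistake 3.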

---

## Minimal Working Example

```cpp
#include <windows.h>
#include <iostream>
#include "zoom_video_sdk_api.h"
#include "zoom_video_sdk_interface.h"
#include "zoom_video_sdk_delegate_interface.h"

USING_ZOOM_VIDEO_SDK_NAMESPACE

bool g_joined = false;

class TestDelegate : public IZoomVideoSDKDelegate {
public:
    void onSessionJoin() override {
        std::cout << "*** onSessionJoin fired! ***" << std::endl;
        g_joined = true;
    }
    
    void onError(ZoomVideoSDKErrors err, int detail) override {
        std::cout << "*** onError: " << err << " ***" << std::endl;
    }
    
    // ... implement all other methods as empty
};

int main() {
    IZoomVideoSDK* sdk = CreateZoomVideoSDKObj();
    
    ZoomVideoSDKInitParams params;
    params.domain = L"https://zoom.us";
    sdk->initialize(params);
    
    sdk->addListener(new TestDelegate());
    
    ZoomVideoSDKSessionContext ctx;
    ctx.sessionName = L"test";
    ctx.userName = L"Bot";
    ctx.token = L"your-jwt";
    ctx.audioOption.connect = false;
    
    sdk->joinSession(ctx);
    
    std::cout << "Starting message loop..." << std::endl;
    
    // THE CRITICAL PART
    while (!g_joined) {
        MSG msg;
        while (PeekMessage(&msg, NULL, 0, 0, PM_REMOVE)) {
            TranslateMessage(&msg);
            DispatchMessage(&msg);
        }
        Sleep(10);
    }
    
    std::cout << "Joined! Exiting..." << std::endl;
    
    sdk->leaveSession(false);
    sdk->cleanup();
    
    return 0;
}
```

---

## Related Documentation

- [Session Join Pattern](../examples/session-join-pattern.md) - Complete working code
- [Common Issues](common-issues.md) - Other troubleshooting
- [SDK Architecture Pattern](../concepts/sdk-architecture-pattern.md) - Event-driven design

---

**TL;DR**: Add a `PeekMessage`/`TranslateMessage`/`DispatchMessage` loop on the same thread that calls `joinSession()`. This is NOT optional.
