---
name: video-sdk/windows
description: "Zoom Video SDK for Windows - C++ integration for video sessions, raw audio/video capture, screen sharing, recording, and real-time communication"
---

# Zoom Video SDK (Windows)

Windows platform support for the Zoom Video SDK. Build custom video applications directly in C++, or in C#/.NET through a C++/CLI wrapper.

For complete documentation, see **[SKILL.md](SKILL.md)**.

## Quick Links

- **[Windows SDK Guide](SKILL.md)** - Complete Windows development guide
- **[API Reference](references/windows-reference.md)** - Complete API documentation
- **Official Docs**: https://developers.zoom.us/docs/video-sdk/windows/

## Features

- Full video session control
- Raw audio/video capture (PCM, YUV I420)
- Raw media injection (virtual audio/video)
- Cloud recording & live streaming
- Multi-architecture support (x64, x86, ARM64)
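
Raw capture and injection both depend on sizing buffers correctly. A minimal sketch of the arithmetic for I420 frames and PCM chunks, assuming tightly packed planes (no row padding) and 16-bit samples; `I420Layout`, `ComputeI420Layout`, and `PcmBytes` are hypothetical helpers, not SDK APIs.

```cpp
#include <cassert>
#include <cstddef>

// Hypothetical helper type (not part of the Zoom Video SDK).
struct I420Layout {
    std::size_t ySize;       // bytes in the luma (Y) plane
    std::size_t chromaSize;  // bytes in each chroma plane (U and V)
    std::size_t uOffset;     // start of U in a contiguous buffer
    std::size_t vOffset;     // start of V in a contiguous buffer
    std::size_t total;       // bytes in the whole frame
};

// Assumption: planes are tightly packed as Y, then U, then V.
I420Layout ComputeI420Layout(std::size_t width, std::size_t height) {
    assert(width > 0 && height > 0);
    const std::size_t ySize = width * height;
    // Chroma is subsampled 2x in both directions; round up for odd sizes.
    const std::size_t chromaSize = ((width + 1) / 2) * ((height + 1) / 2);
    return {ySize, chromaSize, ySize, ySize + chromaSize, ySize + 2 * chromaSize};
}

// Assumption: interleaved 16-bit PCM (2 bytes per sample).
std::size_t PcmBytes(std::size_t sampleRate, std::size_t channels, std::size_t millis) {
    const std::size_t samplesPerChannel = sampleRate * millis / 1000;
    return samplesPerChannel * channels * 2;
}
```

Under these assumptions a 640x360 frame takes 345,600 bytes, and 10 ms of 32 kHz mono audio takes 640 bytes.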

## UI Framework Integration

| Framework | Approach | Guide |
|-----------|----------|-------|
| **Win32** | Direct SDK + Canvas API | [Win32 Guide](examples/dotnet-winforms/README.md#option-1-win32-native-c---direct-sdk) |
| **WinForms** | C++/CLI wrapper + Raw Data | [WinForms Guide](examples/dotnet-winforms/README.md#option-2-winforms-c--ccli-wrapper) |
| **WPF** | C++/CLI wrapper + BitmapSource | [WPF Guide](examples/dotnet-winforms/README.md#option-3-wpf-c--ccli-wrapper) |
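
When the WinForms or WPF path draws raw I420 frames itself, each frame has to be converted to a pixel format the UI framework accepts. A minimal sketch, assuming BT.601 limited-range input, tightly packed planes, and a 32-bit BGRA destination; `I420ToBgra` and `ClampToByte` are hypothetical helpers, not SDK APIs.

```cpp
#include <cassert>
#include <cstddef>
#include <cstdint>

// Hypothetical helper: scale a fixed-point value (8 fractional bits) to 0..255.
static std::uint8_t ClampToByte(int fixedPoint) {
    if (fixedPoint < 0) return 0;
    const int value = fixedPoint >> 8;
    return static_cast<std::uint8_t>(value > 255 ? 255 : value);
}

// Hypothetical helper (not an SDK API).
// Assumptions: BT.601 limited range, no row padding in the Y/U/V planes.
void I420ToBgra(const std::uint8_t* y, const std::uint8_t* u, const std::uint8_t* v,
                int width, int height, std::uint8_t* dst, std::ptrdiff_t dstStride) {
    assert(width > 0 && height > 0);
    const int chromaWidth = (width + 1) / 2;
    for (int row = 0; row < height; ++row) {
        std::uint8_t* out = dst + row * dstStride;
        for (int col = 0; col < width; ++col) {
            // One U and one V sample cover a 2x2 block of luma samples.
            const int chroma = (row / 2) * chromaWidth + col / 2;
            const int c = y[row * width + col] - 16;
            const int d = u[chroma] - 128;
            const int e = v[chroma] - 128;
            out[0] = ClampToByte(298 * c + 516 * d + 128);            // B
            out[1] = ClampToByte(298 * c - 100 * d - 208 * e + 128);  // G
            out[2] = ClampToByte(298 * c + 409 * e + 128);            // R
            out[3] = 255;                                             // A (opaque)
            out += 4;
        }
    }
}
```

The destination stride is a separate parameter because a bitmap row can be longer than `width * 4` bytes; pass the stride the target bitmap reports rather than computing it.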

## C++/CLI Wrapper Patterns (Any Native Library → .NET)

Complete 8-pattern guide for wrapping native C++ libraries:

- [Full Guide](examples/dotnet-winforms/README.md#ccli-wrapper-patterns-for-net-integration)
- Patterns include: `void*`, `gcroot<T^>`, finalizers, strings, arrays, threading, `LockBits`
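
The `void*` and cleanup patterns can be sketched in standard C++ (no `/clr` needed): the wrapper holds the native object as an opaque handle, routes native callbacks back through a context pointer, and releases the handle safely more than once. `NativeSession` and `SessionWrapper` are hypothetical stand-ins, not SDK classes or the guide's exact code.

```cpp
#include <cassert>

// Hypothetical native class standing in for an object from any native library.
class NativeSession {
public:
    using Callback = void (*)(void* context, int code);
    void SetCallback(Callback cb, void* context) { cb_ = cb; context_ = context; }
    void RaiseEvent(int code) { if (cb_) cb_(context_, code); }

private:
    Callback cb_ = nullptr;
    void* context_ = nullptr;
};

// Hypothetical wrapper: stores the native object as an opaque void*.
class SessionWrapper {
public:
    SessionWrapper() : handle_(new NativeSession()) {
        Native()->SetCallback(&SessionWrapper::OnEvent, this);
    }
    ~SessionWrapper() { Release(); }
    SessionWrapper(const SessionWrapper&) = delete;             // single owner
    SessionWrapper& operator=(const SessionWrapper&) = delete;

    // Safe to call repeatedly: deleting a null pointer is a no-op.
    void Release() {
        delete Native();
        handle_ = nullptr;
    }
    bool IsOpen() const { return handle_ != nullptr; }
    int LastCode() const { return lastCode_; }

    // Triggers the native callback so the round trip can be observed.
    void SimulateEvent(int code) {
        assert(IsOpen());
        Native()->RaiseEvent(code);
    }

private:
    // Cast back to the real type before use (never delete a raw void*).
    NativeSession* Native() const { return static_cast<NativeSession*>(handle_); }

    // Static trampoline: recovers the wrapper from the context pointer.
    static void OnEvent(void* context, int code) {
        static_cast<SessionWrapper*>(context)->lastCode_ = code;
    }

    void* handle_;
    int lastCode_ = 0;
};
```

In a C++/CLI `ref class`, the garbage collector can move the managed object, so the native side would hold a `gcroot<T^>` instead of a raw `this` pointer, and the release logic would typically live in the finalizer, with the destructor calling it.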

## Sample Repositories

- **GitHub**: https://github.com/zoom/videosdk-windows-rawdata-sample
- **Local Samples**:
  - `C:\tempsdk\Zoom_VideoSDK_Windows_RawDataDemos\` - C++ demos
  - `C:\tempsdk\videosdk-windows-dotnet-desktop-framework-quickstart\` - C# demos
  - `C:\tempsdk\sdksamples\zoom-video-sdk-windows-2.4.12\` - Official SDK samples
