# Virtual Agent 5-Minute Runbook

## 1. Credentials and Product Access

- Confirm the Virtual Agent license is active.
- Confirm the campaign or entry ID exists and is published.
- Confirm the API key and environment (`us01` or `eu01`) are correct.
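
The local part of these checks can be scripted. A minimal sketch, assuming a hypothetical `checkConfig` helper and a hypothetical config shape (`apiKey`, `env`, `campaignId`, `entryId`); only the `us01` / `eu01` values come from the checklist.

```javascript
// Environments named in the checklist.
const ENVIRONMENTS = ["us01", "eu01"];

// Hypothetical helper: the field names below are assumptions, not SDK names.
// Returns a list of problems; an empty list means the local checks passed.
function checkConfig({ apiKey, env, campaignId, entryId } = {}) {
  const problems = [];
  if (!apiKey) problems.push("API key is missing");
  if (!ENVIRONMENTS.includes(env)) problems.push(`unknown environment: ${env}`);
  if (!campaignId && !entryId) problems.push("campaign or entry ID is missing");
  return problems;
}

// Placeholder values with a mistyped environment.
console.log(checkConfig({ apiKey: "example-key", env: "us1", entryId: "example-entry" }));
```

This only catches missing or mistyped values. It cannot tell whether the license is active, the ID is published, or the key is valid.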

## 2. Browser or WebView Readiness

- Verify the Content Security Policy (CSP) allows the Zoom SDK script, WebSocket connections, media, and WebAssembly (wasm) execution.
- Verify no content blocker or proxy is stripping `zcc-sdk.js`.
- For a WebView, verify JavaScript is enabled.
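
The CSP check can be approximated against the response header. A rough sketch, assuming hypothetical helpers `parseCsp` and `findCspGaps`; the `example.com` hosts are placeholders for whichever origins your SDK deployment actually uses.

```javascript
// Hypothetical helper: maps each directive name to its source list.
// Browsers ignore repeats of a directive, so the first occurrence wins.
function parseCsp(header) {
  const directives = new Map();
  for (const part of header.split(";")) {
    const [name, ...sources] = part.trim().split(/\s+/);
    const key = name.toLowerCase();
    if (key && !directives.has(key)) directives.set(key, sources);
  }
  return directives;
}

// Hypothetical helper: `required` maps a directive to a source it must list.
function findCspGaps(header, required) {
  const csp = parseCsp(header);
  // A missing fetch directive falls back to default-src; with neither, it is unrestricted.
  const sourcesFor = (name) => csp.get(name) ?? csp.get("default-src");
  const gaps = [];
  for (const [directive, source] of Object.entries(required)) {
    const sources = sourcesFor(directive);
    if (sources && !sources.includes(source)) gaps.push(`${directive} lacks ${source}`);
  }
  // WebAssembly compilation needs one of these two keywords.
  const script = sourcesFor("script-src");
  if (script && !script.includes("'wasm-unsafe-eval'") && !script.includes("'unsafe-eval'")) {
    gaps.push("script-src blocks wasm");
  }
  return gaps;
}

// Placeholder origins (assumption), not real Zoom hosts.
console.log(findCspGaps("default-src 'self'; script-src https://sdk.example.com", {
  "script-src": "https://sdk.example.com",
  "connect-src": "wss://ws.example.com", // WebSockets are governed by connect-src
  "media-src": "https://media.example.com",
}));
```

Matching is by exact string, so wildcards, scheme sources, nonces, and `script-src-elem` are not handled. Treat a reported gap as a prompt to check the browser console for CSP violations.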

## 3. Lifecycle Order

- Load the SDK script.
- Wait for the `zoomCampaignSdk:ready` event or `waitForReady()`.
- Register event handlers.
- Call `open()` / `show()` only after the SDK is ready.
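
A minimal sketch of this order using the event path. It assumes `zoomCampaignSdk:ready` is dispatched on `window` and that `open()` lives on `window.zoomCampaignSdk`; `startAgent` and its options are hypothetical names.

```javascript
// Hypothetical helper. Pass the browser's `window` as `win`.
function startAgent(win, { scriptUrl, attributes = {}, registerHandlers }) {
  // Attach the listener before injecting the script so the event cannot be missed.
  // Assumption: the ready event is dispatched on window.
  win.addEventListener(
    "zoomCampaignSdk:ready",
    () => {
      const sdk = win.zoomCampaignSdk;
      registerHandlers(sdk); // handlers first, so early events are observed
      sdk.open(); // assumption: open() is a method of this object
    },
    { once: true },
  );

  const script = win.document.createElement("script");
  script.src = scriptUrl;
  // Attribute names (API key, environment) should come from the SDK docs.
  for (const [name, value] of Object.entries(attributes)) {
    script.setAttribute(name, value);
  }
  // Fires when the script fails to load, for example behind a blocker or proxy.
  script.addEventListener("error", () => console.error(`failed to load ${scriptUrl}`));
  win.document.head.appendChild(script);
}
```

Keeping `open()` inside the ready callback makes the ordering structural, so it does not depend on how long the script takes to load.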

## 4. Native Bridge (Android/iOS)

- Inject `window.zoomCampaignSdk.native` once the SDK is ready.
- Wire up the `exitHandler`, `commonHandler`, and `support_handoff` callbacks.
- Verify the host app implements a URL policy for `target="_blank"` links and `window.open` calls.
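
A sketch of the JavaScript a host app might inject into the WebView. The `{ handle }` shape of the handlers, the delivery of `support_handoff` as a `window` event with a `detail` payload, and the `agentBridge` channel name are all assumptions; check them against the official samples.

```javascript
// Hypothetical channel name, registered by the host app on both platforms.
const CHANNEL = "agentBridge";

// Sends one JSON string to whichever native channel is present.
function postToNative(win, type, payload = null) {
  const message = JSON.stringify({ type, payload });
  const ios = win.webkit?.messageHandlers?.[CHANNEL]; // WKWebView script message handler
  const android = win[CHANNEL]; // object exposed via addJavascriptInterface
  // Assumption: the Android object defines a postMessage(String) method.
  (ios ?? android)?.postMessage(message);
}

// Hypothetical helper. Pass the WebView's `window` as `win`.
function installBridge(win) {
  win.addEventListener("zoomCampaignSdk:ready", () => {
    // Assumption: each handler is an object with a handle() method.
    win.zoomCampaignSdk.native = {
      exitHandler: { handle: () => postToNative(win, "exit") },
      commonHandler: { handle: (event) => postToNative(win, "common", event) },
    };
  });
  // Assumption: support_handoff arrives as a window event carrying `detail`.
  win.addEventListener("support_handoff", (event) =>
    postToNative(win, "support_handoff", event.detail),
  );
}
```

Sending a JSON string on both platforms lets the native sides share one message format. The URL policy is not covered here because it belongs in the native WebView code.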

## 5. Drift Check

- Check for naming drift: the docs say `Virtual Agent`, while the samples say `Virtual Assistant` / `LiveSDK`.
- Treat the `openURL` command path as legacy/deprecated; prefer DOM links or `window.open`.
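
Both checks can be run as a text scan over docs or source files. A small sketch, where `findDrift` is a hypothetical helper and the term list holds only the names mentioned in this section.

```javascript
// Terms from the drift checklist, each with a short note.
const DRIFT_TERMS = {
  "Virtual Assistant": "sample naming; docs say Virtual Agent",
  LiveSDK: "sample naming; docs say Virtual Agent",
  openURL: "legacy command path; prefer a DOM link or window.open",
};

// Hypothetical helper: reports each term found, with its 1-based line number.
// Matching is a case-sensitive substring search.
function findDrift(text) {
  const hits = [];
  text.split("\n").forEach((line, index) => {
    for (const [term, note] of Object.entries(DRIFT_TERMS)) {
      if (line.includes(term)) hits.push({ line: index + 1, term, note });
    }
  });
  return hits;
}

console.log(findDrift("Virtual Agent setup\nhandle openURL here"));
```

Review hits by hand before renaming anything, since a match may be an identifier the sample code depends on.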
