---
name: build-zoom-virtual-agent
description: "Reference skill for Zoom Virtual Agent. Use after routing to a virtual-agent workflow when implementing web embeds, Android or iOS wrapper integrations, knowledge-base sync, lifecycle handling, or troubleshooting."
triggers:
  - "virtual agent"
  - "zva"
  - "virtual assistant sdk"
  - "knowledge base sync"
---

# /build-zoom-virtual-agent

Background reference for Zoom Virtual Agent across:
- Web campaign/chat embeds.
- Android WebView wrappers.
- iOS WKWebView wrappers.
- Knowledge-base sync and custom API ingestion.

Official docs:
- https://developers.zoom.us/docs/virtual-agent/
- https://developers.zoom.us/docs/virtual-agent/web/
- https://developers.zoom.us/docs/virtual-agent/android/
- https://developers.zoom.us/docs/virtual-agent/ios/

## Routing Guardrail

- If the user is implementing Contact Center app surfaces inside the Zoom client, chain with [../contact-center/SKILL.md](../contact-center/SKILL.md).
- If the user needs backend knowledge-base CRUD or automation scripts, chain with [../rest-api/SKILL.md](../rest-api/SKILL.md) and [../oauth/SKILL.md](../oauth/SKILL.md).
- If the user asks only for a website bot embed and campaign controls, stay on [web/SKILL.md](web/SKILL.md).
- If the user asks for native mobile wrappers around web chat, route to [android/SKILL.md](android/SKILL.md) or [ios/SKILL.md](ios/SKILL.md).
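
The rules above can be read as one platform route plus optional chained skills. A minimal sketch, assuming the rules combine when a request matches more than one; `RequestNeeds` and `skillsFor` are hypothetical names, and only the skill paths come from the list.

```typescript
// Hypothetical summary of what the user is asking for.
interface RequestNeeds {
  platform?: "web" | "android" | "ios"; // omitted for backend-only work
  contactCenterSurface?: boolean; // app surfaces inside the Zoom client
  kbAutomation?: boolean; // knowledge-base CRUD or automation scripts
}

// Hypothetical helper: returns the skill files to load, platform route first.
function skillsFor(needs: RequestNeeds): string[] {
  const skills: string[] = [];
  if (needs.platform) {
    skills.push(`${needs.platform}/SKILL.md`);
  }
  // Assumption: chained skills are added on top of the platform route.
  if (needs.contactCenterSurface) {
    skills.push("../contact-center/SKILL.md");
  }
  if (needs.kbAutomation) {
    skills.push("../rest-api/SKILL.md", "../oauth/SKILL.md");
  }
  return skills;
}
```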

## Quick Links

1. [concepts/architecture-and-lifecycle.md](concepts/architecture-and-lifecycle.md)
2. [scenarios/high-level-scenarios.md](scenarios/high-level-scenarios.md)
3. [references/versioning-and-drift.md](references/versioning-and-drift.md)
4. [references/samples-validation.md](references/samples-validation.md)
5. [references/environment-variables.md](references/environment-variables.md)
6. [troubleshooting/common-drift-and-breaks.md](troubleshooting/common-drift-and-breaks.md)
7. [RUNBOOK.md](RUNBOOK.md)

Platform skills:
- [web/SKILL.md](web/SKILL.md)
- [android/SKILL.md](android/SKILL.md)
- [ios/SKILL.md](ios/SKILL.md)

## Common Lifecycle Pattern

1. Configure a campaign or entry ID in the Virtual Agent admin settings.
2. Initialize the SDK in the web page or WebView container.
3. Wait for readiness (`zoomCampaignSdk:ready` or `waitForReady()`) before calling APIs.
4. Register bridge handlers (`exitHandler`, `commonHandler`, `support_handoff`) when native orchestration is needed.
5. Handle conversation lifecycle events (`engagement_started`, `engagement_ended`) and update UI state to match.
6. End the chat (`endChat`) and clean up listeners.
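
Steps 3, 5, and 6 can be sketched as follows (step 4 is platform-specific and left out). The event names and `endChat` come from the list above. `zoomCampaignSdk:ready` fires on `window`, the SDK is then exposed as `window.zoomCampaignSdk`, and it has an `on` subscription method. `bindLifecycle` and the interfaces are hypothetical, so check the shapes against the official web docs.

```typescript
type EngagementEvent = "engagement_started" | "engagement_ended";
type Listener = () => void;

// The part of the SDK surface that this sketch uses.
interface CampaignSdk {
  on(event: EngagementEvent, listener: Listener): void;
  endChat(): void;
}

// Host object; in a browser or WebView this would be `window`.
interface SdkHost {
  zoomCampaignSdk?: CampaignSdk;
  addEventListener(type: string, listener: Listener): void;
  removeEventListener(type: string, listener: Listener): void;
}

// Hypothetical helper: subscribes once the SDK is ready, returns a teardown.
function bindLifecycle(
  host: SdkHost,
  onEngagementChange: (active: boolean) => void
): () => void {
  let sdk: CampaignSdk | undefined;
  const started: Listener = () => {
    if (sdk) onEngagementChange(true);
  };
  const ended: Listener = () => {
    if (sdk) onEngagementChange(false);
  };

  const onReady: Listener = () => {
    if (sdk) return; // ignore repeated ready events
    sdk = host.zoomCampaignSdk;
    sdk?.on("engagement_started", started);
    sdk?.on("engagement_ended", ended);
  };
  host.addEventListener("zoomCampaignSdk:ready", onReady);

  return () => {
    host.removeEventListener("zoomCampaignSdk:ready", onReady);
    if (!sdk) return; // never became ready, so no SDK calls are made
    sdk.endChat();
    sdk = undefined; // silences the listeners and makes a second teardown call a no-op
  };
}
```

Call `bindLifecycle(window, ...)` before the SDK script loads: a listener added after the ready event has fired never runs. Prefer `waitForReady()` when it is available.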

## High-Level Scenarios

- Website campaign launcher with contextual customer attributes.
- Mobile app WebView chat with a native close/handoff bridge.
- External URL handling with a policy that chooses between the system browser and an in-app browser.
- Knowledge-base sync from external systems using a custom API connector.
- Cross-team support flow that escalates from the bot to live support with a handoff payload.
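
For the external URL scenario, one possible policy is a host allowlist. A minimal sketch, assuming trusted HTTPS hosts stay in-app, other HTTPS, `mailto:`, and `tel:` links go to the system, and everything else is blocked. `chooseUrlTarget` and these rules are hypothetical, not SDK behavior.

```typescript
type UrlTarget = "in-app" | "system" | "block";

// Hypothetical policy helper; the rules are assumptions to adapt per app.
function chooseUrlTarget(
  rawUrl: string,
  inAppHosts: ReadonlySet<string> // lowercase hostnames
): UrlTarget {
  let url: URL;
  try {
    url = new URL(rawUrl);
  } catch {
    return "block"; // malformed or relative URL
  }
  if (url.protocol === "mailto:" || url.protocol === "tel:") {
    return "system"; // let the OS pick the mail or phone app
  }
  if (url.protocol !== "https:") {
    return "block"; // for example javascript:, file:, or plain http:
  }
  // Exact match on the parsed hostname, not a substring test on the raw URL.
  return inAppHosts.has(url.hostname) ? "in-app" : "system";
}
```

Matching the parsed hostname exactly keeps a lookalike such as `help.example.com.attacker.test` from opening in-app when only `help.example.com` is trusted. The same rules can be ported to the native navigation callback on Android or iOS.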

## Chaining

- Contact Center app/web/mobile patterns: [../contact-center/SKILL.md](../contact-center/SKILL.md)
- OAuth app setup and tokens: [../oauth/SKILL.md](../oauth/SKILL.md)
- API workflows for KB automation: [../rest-api/SKILL.md](../rest-api/SKILL.md)
- Event-driven backend follow-up: [../webhooks/SKILL.md](../webhooks/SKILL.md)

## Operations

- [RUNBOOK.md](RUNBOOK.md) - 5-minute preflight and debugging checklist.
