---
name: virtual-agent/android
description: "Zoom Virtual Agent Android integration via WebView. Use for Java/Kotlin bridge callbacks, native URL handling, support_handoff relay, and lifecycle-safe embedding."
user-invocable: false
triggers:
  - "virtual agent android"
  - "android webview zva"
  - "zoomCampaignSdk:ready android"
  - "support_handoff android"
  - "javascriptinterface"
---

# Zoom Virtual Agent - Android

Official docs:
- https://developers.zoom.us/docs/virtual-agent/android/

## Quick Links

1. [concepts/webview-lifecycle.md](concepts/webview-lifecycle.md)
2. [examples/js-bridge-patterns.md](examples/js-bridge-patterns.md)
3. [references/android-reference-map.md](references/android-reference-map.md)
4. [troubleshooting/common-issues.md](troubleshooting/common-issues.md)

## Integration Model

- Load the campaign URL in an Android `WebView`.
- Inject the runtime context (`window.zoomCampaignSdkConfig`) into the page.
- Register a JavaScript bridge that handles `exitHandler`, `commonHandler`, and `support_handoff`.
- Apply the URL policy in `shouldOverrideUrlLoading` and, optionally, in the multi-window callbacks.
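The config injection and bridge steps above can be sketched in plain Java, with Android types left out so the class runs anywhere. This is a minimal sketch: `AgentBridge`, the `AndroidBridge` global, and the method names are hypothetical. The `window.zoomCampaignSdk.native` shape and the use of `event.detail` for `support_handoff` are assumptions to verify against the official docs.

```java
import java.util.concurrent.Executor;
import java.util.function.Consumer;

/** Hypothetical bridge. On Android, annotate the three public methods with @JavascriptInterface. */
class AgentBridge {
    /** Hypothetical global name under which the bridge is exposed to JavaScript. */
    static final String NAME = "AndroidBridge";

    private final Executor uiThread;
    private final Runnable onExit;
    private final Consumer<String> onCommon;
    private final Consumer<String> onHandoff;

    AgentBridge(Executor uiThread, Runnable onExit,
                Consumer<String> onCommon, Consumer<String> onHandoff) {
        this.uiThread = uiThread;
        this.onExit = onExit;
        this.onCommon = onCommon;
        this.onHandoff = onHandoff;
    }

    // WebView calls bridge methods on a background thread, so each one
    // hands its work to the supplied executor.
    public void exit() {
        uiThread.execute(onExit);
    }

    public void common(String json) {
        uiThread.execute(() -> onCommon.accept(json));
    }

    public void handoff(String json) {
        uiThread.execute(() -> onHandoff.accept(json));
    }

    /** Builds the script to inject. configJson must be trusted, already-serialized JSON. */
    static String bootstrapScript(String configJson) {
        return String.join("\n",
            "window.zoomCampaignSdkConfig = " + configJson + ";",
            // Assumption: the SDK reads its handlers from zoomCampaignSdk.native.
            "window.addEventListener('zoomCampaignSdk:ready', function () {",
            "  window.zoomCampaignSdk.native = {",
            "    exitHandler: { handle: function () { " + NAME + ".exit(); } },",
            "    commonHandler: { handle: function (e) { " + NAME + ".common(JSON.stringify(e)); } }",
            "  };",
            "});",
            // Assumption: support_handoff is a window event whose payload is in event.detail.
            "window.addEventListener('support_handoff', function (e) {",
            "  " + NAME + ".handoff(JSON.stringify(e.detail));",
            "});");
    }
}
```

On Android, pass `activity::runOnUiThread` as the executor, enable JavaScript with `webView.getSettings().setJavaScriptEnabled(true)`, and call `webView.addJavascriptInterface(bridge, AgentBridge.NAME)` before `loadUrl`. Injection timing matters: a listener added after `zoomCampaignSdk:ready` has already fired never runs.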

## Hard Guardrails

- Initialize handlers before expecting JS callbacks.
- Treat legacy `openURL` command handling as compatibility path only.
- Prefer DOM links or `window.open` handling plus explicit native routing.
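One way to keep native routing explicit is to send every navigation source through a single policy. The sketch below assumes an allowlist of one campaign host plus the `https`, `mailto`, and `tel` schemes; `UrlPolicy`, its methods, and the scheme list are hypothetical and should be adapted to the app.

```java
import java.net.URI;
import java.net.URISyntaxException;
import java.util.Locale;
import java.util.function.Consumer;

/** Hypothetical URL policy shared by links, window.open, and legacy openURL. */
class UrlPolicy {
    enum Route { IN_WEBVIEW, EXTERNAL_APP, BLOCK }

    private final String campaignHost;
    private final Consumer<String> openExternally;

    UrlPolicy(String campaignHost, Consumer<String> openExternally) {
        this.campaignHost = campaignHost;
        this.openExternally = openExternally;
    }

    /** Classifies a URL; anything malformed or not allowlisted is blocked. */
    Route route(String url) {
        if (url == null) {
            return Route.BLOCK;
        }
        URI uri;
        try {
            uri = new URI(url);
        } catch (URISyntaxException e) {
            return Route.BLOCK;
        }
        String scheme = uri.getScheme() == null ? "" : uri.getScheme().toLowerCase(Locale.ROOT);
        switch (scheme) {
            case "https":
                if (uri.getHost() == null) {
                    return Route.BLOCK;
                }
                // Exact host match, so lookalike hosts never load inside the bridged WebView.
                return uri.getHost().equalsIgnoreCase(campaignHost)
                    ? Route.IN_WEBVIEW : Route.EXTERNAL_APP;
            case "mailto": // Assumption: the app wants these two schemes handed to other apps.
            case "tel":
                return Route.EXTERNAL_APP;
            default:
                return Route.BLOCK;
        }
    }

    /** Return value for shouldOverrideUrlLoading: true cancels the load in the WebView. */
    boolean shouldOverride(String url) {
        Route route = route(url);
        if (route == Route.EXTERNAL_APP) {
            openExternally.accept(url);
        }
        return route != Route.IN_WEBVIEW;
    }

    /** Compatibility path for legacy openURL; loadInWebView stands in for WebView.loadUrl. */
    void handleLegacyOpenUrl(String url, Consumer<String> loadInWebView) {
        if (!shouldOverride(url)) {
            loadInWebView.accept(url);
        }
    }
}
```

On Android, return `policy.shouldOverride(request.getUrl().toString())` from `shouldOverrideUrlLoading`, and back `openExternally` with an `Intent.ACTION_VIEW` launch. With `setSupportMultipleWindows(true)`, new windows arrive in `WebChromeClient.onCreateWindow`, which does not receive the target URL, so the policy has to be applied in the client of the `WebView` supplied for the new window.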

## Chaining

- Product-level patterns: [../SKILL.md](../SKILL.md)
- Contact Center mobile scope: [../../contact-center/android/SKILL.md](../../contact-center/android/SKILL.md)
