# Android WebView Lifecycle

1. Build the launch `Intent` with the URL and policy flags.
2. Configure the WebView through `WebSettings` (`setJavaScriptEnabled(true)`, optionally `setSupportMultipleWindows(true)` for multi-window support).
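3. Inject the user context config before the user interacts with the page.
4. Inject the bridge script when `zoomCampaignSdk:ready` fires.
5. Handle callbacks via `@JavascriptInterface` methods (these run on a background thread, so post UI work to the main thread).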
6. Route URL actions and handoff payloads.
7. Close the view and release references on exit (for example, `removeJavascriptInterface` and `WebView.destroy()`).
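
The bridge script (step 4) and URL routing (step 6) can be kept free of Android types, which makes them easy to unit test. The following is a minimal sketch, assuming `zoomCampaignSdk:ready` is dispatched on `window`. The class name, the `Route` values, the `onReady()` callback, and the host allowlist policy are hypothetical and are not part of the Zoom SDK.

```java
import java.net.URI;
import java.net.URISyntaxException;
import java.util.Locale;
import java.util.Set;

// Hypothetical helper: names and routing policy are illustrative assumptions.
final class WebViewLifecycleHelper {

    // Hypothetical routing outcomes for a URL the page tries to open.
    enum Route { LOAD_IN_WEBVIEW, OPEN_EXTERNALLY, BLOCK }

    private WebViewLifecycleHelper() {}

    // Step 4: build a script that calls into native code once the SDK is ready.
    // Assumption: the event fires on `window`, and the native bridge object
    // exposes a hypothetical onReady() method marked @JavascriptInterface.
    static String bridgeScript(String bridgeName) {
        // Accept only plain JS identifiers so the name cannot inject script.
        if (!bridgeName.matches("[A-Za-z_$][A-Za-z0-9_$]*")) {
            throw new IllegalArgumentException("Invalid bridge name: " + bridgeName);
        }
        return "window.addEventListener('zoomCampaignSdk:ready', function () {"
                + " window." + bridgeName + ".onReady();"
                + " }, { once: true });";
    }

    // Step 6: decide where a URL goes. trustedHosts is assumed to be lowercase.
    static Route route(String url, Set<String> trustedHosts) {
        URI uri;
        try {
            uri = new URI(url);
        } catch (URISyntaxException e) {
            return Route.BLOCK; // Malformed URLs are never loaded.
        }
        String scheme = uri.getScheme();
        if (scheme == null) {
            return Route.BLOCK; // No scheme: nothing to route on.
        }
        switch (scheme.toLowerCase(Locale.ROOT)) {
            case "https":
                String host = uri.getHost();
                if (host == null) {
                    return Route.BLOCK;
                }
                // Only allowlisted hosts stay inside the WebView that holds the bridge.
                return trustedHosts.contains(host.toLowerCase(Locale.ROOT))
                        ? Route.LOAD_IN_WEBVIEW
                        : Route.OPEN_EXTERNALLY;
            case "http":
            case "tel":
            case "mailto":
                return Route.OPEN_EXTERNALLY; // Hand off to the browser, dialer, or mail app.
            default:
                return Route.BLOCK; // javascript:, file:, and unknown schemes.
        }
    }
}
```

In an app, the bridge object would typically be registered with `WebView.addJavascriptInterface` before the page loads, the script passed to `WebView.evaluateJavascript` early enough that the listener exists before the event fires, and `route` called from `WebViewClient.shouldOverrideUrlLoading`. Sending untrusted hosts outside the WebView matters because an injected bridge object is visible to every page the WebView loads.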
