# Android JS Bridge Patterns

## Inject Native Bridge

```kotlin
private fun injectJavaScriptFunction() {
    val js = """
        javascript: window.addEventListener('zoomCampaignSdk:ready', () => {
            if (window.zoomCampaignSdk) {
                window.zoomCampaignSdk.native = {
                    exitHandler: { handle: function() { AndroidExit.handleExit(); } },
                    commonHandler: { handle: function(e) { AndroidCommon.handleCommon(JSON.stringify(e)); } }
                };
            }
        });
    """.trimIndent()
    webView.loadUrl(js)
}
```
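
The injected script calls `AndroidExit.handleExit()` and `AndroidCommon.handleCommon(...)`, so both objects must exist on the page. A minimal sketch of the native side, assuming plain Kotlin callbacks; `ExitBridge`, `CommonBridge`, `registerNativeBridge`, `onExit`, and `onCommon` are hypothetical names, while the JavaScript object and method names match the script above.

```kotlin
import android.annotation.SuppressLint
import android.os.Handler
import android.os.Looper
import android.webkit.JavascriptInterface
import android.webkit.WebView

// Hypothetical class backing the `AndroidExit` JavaScript object.
class ExitBridge(private val onExit: () -> Unit) {
    private val mainHandler = Handler(Looper.getMainLooper())

    @JavascriptInterface
    fun handleExit() {
        // Bridge methods run on a background thread, so hop to the main thread.
        mainHandler.post { onExit() }
    }
}

// Hypothetical class backing the `AndroidCommon` JavaScript object.
class CommonBridge(private val onCommon: (String?) -> Unit) {
    private val mainHandler = Handler(Looper.getMainLooper())

    @JavascriptInterface
    fun handleCommon(payload: String?) {
        // The payload is forwarded unparsed; its schema is not assumed here.
        mainHandler.post { onCommon(payload) }
    }
}

// Hypothetical helper: call before loading the page.
@SuppressLint("SetJavaScriptEnabled")
fun registerNativeBridge(
    webView: WebView,
    onExit: () -> Unit,
    onCommon: (String?) -> Unit
) {
    webView.settings.javaScriptEnabled = true
    // The second argument is the global name visible to JavaScript.
    webView.addJavascriptInterface(ExitBridge(onExit), "AndroidExit")
    webView.addJavascriptInterface(CommonBridge(onCommon), "AndroidCommon")
}
```

Objects added with `addJavascriptInterface` become visible only on the next page load, and every frame in the `WebView` can call them. Keep the exposed methods narrow and treat each payload as untrusted input.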

## Handoff Relay

```kotlin
private fun injectHandoffFunction() {
    val js = """
        javascript: window.addEventListener('support_handoff', (e) => {
            AndroidHandoff.handleHandoff(JSON.stringify(e.detail));
        });
    """.trimIndent()
    webView.loadUrl(js)
}
```
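
One possible receiver for the relayed event is sketched here, assuming `e.detail` serializes to a JSON object. `HandoffBridge`, `registerHandoffBridge`, `onHandoff`, and the log tag are hypothetical; no payload fields are assumed.

```kotlin
import android.os.Handler
import android.os.Looper
import android.util.Log
import android.webkit.JavascriptInterface
import android.webkit.WebView
import org.json.JSONException
import org.json.JSONObject

// Hypothetical class backing the `AndroidHandoff` JavaScript object.
class HandoffBridge(private val onHandoff: (JSONObject) -> Unit) {
    private val mainHandler = Handler(Looper.getMainLooper())

    @JavascriptInterface
    fun handleHandoff(payload: String?) {
        if (payload == null) return
        // Assumption: the event detail is a JSON object. Anything else is dropped.
        val detail = try {
            JSONObject(payload)
        } catch (e: JSONException) {
            Log.w("HandoffBridge", "Ignoring malformed handoff payload", e)
            return
        }
        // Deliver on the main thread so the callback can update the UI.
        mainHandler.post { onHandoff(detail) }
    }
}

// Hypothetical helper: call before loading the page, with JavaScript enabled.
fun registerHandoffBridge(webView: WebView, onHandoff: (JSONObject) -> Unit) {
    webView.addJavascriptInterface(HandoffBridge(onHandoff), "AndroidHandoff")
}
```

Parsing inside the bridge method keeps missing or malformed payloads away from UI code, so the callback only ever sees a valid `JSONObject`.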

## URL Governance

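- Override `WebViewClient.shouldOverrideUrlLoading` to choose between in-app and system-browser handling: return `false` to let the `WebView` load the URL, or `true` when the app handles it.
- To handle `target="_blank"` links, enable `WebSettings.setSupportMultipleWindows(true)` and override `WebChromeClient.onCreateWindow`.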
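
A minimal sketch combining both rules, assuming API level 24 or later and a simple policy: allowlisted HTTPS hosts stay in-app, other web links open in the system browser, and non-web schemes are blocked. `applyUrlPolicy`, `openExternally`, `inAppHosts`, and the policy itself are assumptions for illustration.

```kotlin
import android.app.Activity
import android.content.ActivityNotFoundException
import android.content.Intent
import android.net.Uri
import android.os.Message
import android.util.Log
import android.webkit.WebChromeClient
import android.webkit.WebResourceRequest
import android.webkit.WebView
import android.webkit.WebViewClient

// Hypothetical helper: hand http(s) links to the system and ignore other schemes.
private fun openExternally(activity: Activity, uri: Uri) {
    if (uri.scheme != "https" && uri.scheme != "http") return
    try {
        activity.startActivity(Intent(Intent.ACTION_VIEW, uri))
    } catch (e: ActivityNotFoundException) {
        Log.w("UrlPolicy", "No app available to open the link", e)
    }
}

// Hypothetical helper: `inAppHosts` is an app-defined allowlist of host names.
fun applyUrlPolicy(activity: Activity, webView: WebView, inAppHosts: Set<String>) {
    webView.webViewClient = object : WebViewClient() {
        override fun shouldOverrideUrlLoading(view: WebView, request: WebResourceRequest): Boolean {
            // Assumed policy: subframe navigations are left to the WebView.
            if (!request.isForMainFrame) return false
            val uri = request.url
            if (uri.scheme == "https" && uri.host.orEmpty() in inAppHosts) return false
            openExternally(activity, uri)
            return true
        }
    }

    // Required for target="_blank" links to reach onCreateWindow.
    webView.settings.setSupportMultipleWindows(true)
    webView.webChromeClient = object : WebChromeClient() {
        override fun onCreateWindow(
            view: WebView,
            isDialog: Boolean,
            isUserGesture: Boolean,
            resultMsg: Message
        ): Boolean {
            // Reject windows the user did not trigger.
            if (!isUserGesture) return false
            // A temporary, unattached WebView receives the navigation and exposes its URL.
            val popup = WebView(view.context)
            popup.webViewClient = object : WebViewClient() {
                override fun shouldOverrideUrlLoading(view: WebView, request: WebResourceRequest): Boolean {
                    openExternally(activity, request.url)
                    // Post through the main WebView so cleanup runs after this callback.
                    webView.post { popup.destroy() }
                    return true
                }
            }
            val transport = resultMsg.obj as WebView.WebViewTransport
            transport.webView = popup
            resultMsg.sendToTarget()
            return true
        }
    }
}
```

`onCreateWindow` does not receive the target URL, which is why the sketch uses a temporary `WebView` to capture it. Assigning `webViewClient` or `webChromeClient` replaces any existing client, so merge these overrides into the clients that already handle page callbacks.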
