# Android Reference Map

## Core Docs

- Get started: https://developers.zoom.us/docs/virtual-agent/android/get-started/
- Integration scenarios: https://developers.zoom.us/docs/virtual-agent/android/integration-scenarios/
- JavaScript events: https://developers.zoom.us/docs/virtual-agent/android/javascript-events/
- Resources: https://developers.zoom.us/docs/virtual-agent/android/resources/

## Observed Sample Patterns

- Java and Kotlin implementations follow the same bridge contract.
- Bridge command routing centers on `commonHandler` JSON payloads.
- `support_handoff` events are emitted from JavaScript and consumed in the native layer.
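
The routing and handoff patterns above can be sketched in plain Java, with no Android dependencies. The names `commonHandler` and `support_handoff` and the `cmd` payload field come from the samples; `cmd` belongs to the legacy command contract (`{"cmd":"openURL","value":"..."}`) that the samples still document while marking it deprecated. The `VirtualAgentBridge` class, the `register` and `onSupportHandoff` methods, the boolean return value, and the separate handoff entry point are all hypothetical. A regular expression stands in for a real JSON parser so the sketch stays self-contained; check the JavaScript events page for the actual payload shape.

```java
import java.util.Map;
import java.util.concurrent.ConcurrentHashMap;
import java.util.function.Consumer;
import java.util.regex.Matcher;
import java.util.regex.Pattern;

// Hypothetical native-side bridge object; not the Zoom sample's actual class.
class VirtualAgentBridge {
    // Reads "cmd" from the samples' legacy, deprecated shape: {"cmd":"openURL","value":"..."}.
    // This regex is a stand-in for a JSON parser and ignores nesting and escapes.
    private static final Pattern CMD_FIELD =
            Pattern.compile("\"cmd\"\\s*:\\s*\"([^\"]*)\"");

    // Concurrent map so registration and dispatch can happen on different threads.
    private final Map<String, Consumer<String>> routes = new ConcurrentHashMap<>();
    private final Consumer<String> handoffListener;

    VirtualAgentBridge(Consumer<String> handoffListener) {
        this.handoffListener = handoffListener;
    }

    // Hypothetical helper: maps a command name to its native handler.
    void register(String command, Consumer<String> handler) {
        routes.put(command, handler);
    }

    // Dispatches the raw payload to the handler registered for its command.
    // Returns false when the payload is null, has no command, or is unregistered.
    public boolean commonHandler(String json) {
        if (json == null) {
            return false;
        }
        Matcher matcher = CMD_FIELD.matcher(json);
        if (!matcher.find()) {
            return false;
        }
        Consumer<String> handler = routes.get(matcher.group(1));
        if (handler == null) {
            return false;
        }
        handler.accept(json);
        return true;
    }

    // Hypothetical entry point that a JavaScript support_handoff listener would call.
    public void onSupportHandoff(String json) {
        handoffListener.accept(json);
    }
}
```

Assuming the bridge is hosted in an Android `WebView`, the two public methods would be annotated with `@JavascriptInterface` and the object exposed through `WebView.addJavascriptInterface`. Those calls arrive on a background thread, so handlers that touch views need to post their work to the main thread.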
