# Android Common Issues

## Bridge Callback Never Fires

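- Ensure JS bridge injection runs only after the page has finished loading and the SDK is ready.
- Ensure the names passed to `addJavascriptInterface` exactly match the handler names the injected script uses (JavaScript names are case-sensitive).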
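
A minimal sketch of both checks: a gate that injects once per page load, only after both signals arrive, and a single constant for the bridge name so the two sides cannot drift. `BridgeGate` is a hypothetical name, not part of the Zoom SDK. The Android calls are left out so the logic runs on a plain JVM.

```java
import java.util.function.Consumer;

/** Hypothetical helper: injects the bridge script once per page load. */
final class BridgeGate {
    // Reuse this constant in addJavascriptInterface.
    static final String BRIDGE_NAME = "AndroidExit";

    private final Consumer<String> evaluate; // receives the script to run
    private boolean pageLoaded;
    private boolean sdkReady;
    private boolean injected;

    BridgeGate(Consumer<String> evaluate) {
        this.evaluate = evaluate;
    }

    /** A new navigation discards the previous page's JS state, so reset. */
    synchronized void onPageStarted() {
        pageLoaded = false;
        sdkReady = false;
        injected = false;
    }

    synchronized void onPageFinished() {
        pageLoaded = true;
        injectIfReady();
    }

    synchronized void onSdkReady() {
        sdkReady = true;
        injectIfReady();
    }

    /** Fires only when both signals are in, regardless of their order. */
    private void injectIfReady() {
        if (pageLoaded && sdkReady && !injected) {
            injected = true;
            evaluate.accept(script());
        }
    }

    // Registers exitHandler on window.zoomCampaignSdk.native.
    static String script() {
        return "window.zoomCampaignSdk.native = { exitHandler: { handle: function () { window."
                + BRIDGE_NAME + ".handleExit(); } } };";
    }
}
```

On Android, bridge methods run on a background thread while `evaluateJavascript` must run on the UI thread, so the consumer would typically be `js -> webView.post(() -> webView.evaluateJavascript(js, null))`. Bridge methods also need the `@JavascriptInterface` annotation to be visible from JavaScript.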

## Link Opens in Wrong Context

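- Implement both `shouldOverrideUrlLoading` and multi-window handling (`setSupportMultipleWindows(true)` plus `onCreateWindow`).
- Handle `_self` (same window) and `_blank` (new window) link targets as separate, explicit paths.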
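
One way to keep the two paths consistent is a single routing function that both callbacks consult. This is a sketch under an assumed policy (HTTPS only, `_self` links to allowlisted hosts stay in the WebView, everything else opens externally); `LinkRouter`, its enums, and the allowlist are hypothetical.

```java
import java.net.URI;
import java.net.URISyntaxException;
import java.util.HashSet;
import java.util.Locale;
import java.util.Set;

/** Hypothetical routing policy shared by both WebView callbacks. */
final class LinkRouter {
    enum Target { SELF, BLANK }
    enum Action { LOAD_IN_WEBVIEW, OPEN_EXTERNALLY, BLOCK }

    private final Set<String> inAppHosts; // lowercase host names

    LinkRouter(Set<String> inAppHosts) {
        this.inAppHosts = new HashSet<>(inAppHosts);
    }

    Action route(String url, Target target) {
        final URI uri;
        try {
            uri = new URI(url);
        } catch (URISyntaxException e) {
            return Action.BLOCK; // malformed URLs are never followed
        }
        // Assumption: only HTTPS links with a host are allowed.
        if (!"https".equalsIgnoreCase(uri.getScheme()) || uri.getHost() == null) {
            return Action.BLOCK;
        }
        // _blank always leaves the WebView so the current page is not replaced.
        if (target == Target.BLANK) {
            return Action.OPEN_EXTERNALLY;
        }
        // _self stays in place only for allowlisted hosts.
        String host = uri.getHost().toLowerCase(Locale.ROOT);
        return inAppHosts.contains(host)
                ? Action.LOAD_IN_WEBVIEW
                : Action.OPEN_EXTERNALLY;
    }
}
```

In this sketch, `shouldOverrideUrlLoading` on the main WebView passes `Target.SELF` and returns `false` only for `LOAD_IN_WEBVIEW`, while the `onCreateWindow` path passes `Target.BLANK`. Without multi-window support enabled, `_blank` links load in the current WebView instead of reaching `onCreateWindow`.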

## Deprecated `openURL` Path

- Avoid relying on the `{"cmd":"openURL"...}` command as the primary way to open links.
- Prefer an anchor element or `window.open`, combined with a native policy that intercepts the navigation.
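
A minimal sketch of the two preferred link forms, assuming your own code generates the markup or script. `LinkMarkup` and its methods are hypothetical, and the HTTPS-only check is an assumed policy. Both forms produce an ordinary navigation that native code can intercept.

```java
import java.net.URI;

/** Hypothetical helper that builds standard link forms. */
final class LinkMarkup {
    private LinkMarkup() {}

    /** Anchor form: opens in a new window when the user taps it. */
    static String anchor(String url, String label) {
        return "<a href=\"" + escapeHtml(checked(url)) + "\" target=\"_blank\">"
                + escapeHtml(label) + "</a>";
    }

    /** Script form: URI parsing rejects double quotes and backslashes. */
    static String windowOpen(String url) {
        return "window.open(\"" + checked(url) + "\", \"_blank\");";
    }

    // Assumption: HTTPS only. URI.create throws on malformed input.
    private static String checked(String url) {
        URI uri = URI.create(url);
        if (!"https".equalsIgnoreCase(uri.getScheme())) {
            throw new IllegalArgumentException("Unsupported scheme");
        }
        return uri.toASCIIString();
    }

    // Escape "&" first so later replacements are not double-escaped.
    private static String escapeHtml(String text) {
        return text.replace("&", "&amp;")
                .replace("<", "&lt;")
                .replace(">", "&gt;")
                .replace("\"", "&quot;");
    }
}
```

The anchor form is usually the safer default: a `window.open` call made without a user gesture is blocked unless `setJavaScriptCanOpenWindowsAutomatically(true)` is set.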

## Campaign Works on Web but Not Mobile

- Verify that campaign targeting includes mobile.
- Verify that the WebView build uses the same API key and environment pair as the web deployment.
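
These two checks can be sketched as a small diagnostic for a debug build or test. `CampaignCheck` and its parameters are hypothetical; it assumes you supply the values from your own configuration, since no SDK call is used here.

```java
import java.util.ArrayList;
import java.util.List;
import java.util.Objects;

/** Hypothetical diagnostic comparing web and WebView configuration. */
final class CampaignCheck {
    private CampaignCheck() {}

    // Assumption: the caller reads these values from its own config.
    static List<String> findProblems(String webKey, String webEnv,
                                     String webViewKey, String webViewEnv,
                                     boolean targetsMobile) {
        List<String> problems = new ArrayList<>();
        if (!targetsMobile) {
            problems.add("Campaign targeting excludes mobile");
        }
        // Report the mismatch without echoing the key itself into logs.
        if (!Objects.equals(webKey, webViewKey)) {
            problems.add("API key differs between web and WebView");
        }
        if (!Objects.equals(webEnv, webViewEnv)) {
            problems.add("Environment differs: " + webEnv + " vs " + webViewEnv);
        }
        return problems; // empty when both checks pass
    }
}
```

Checking the key and environment separately shows which half of the pair drifted.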
