# Architecture and Lifecycle

## Architecture

```text
Web or Mobile Host App
  -> Zoom Campaign SDK (zcc-sdk.js)
  -> Campaign or Entry routing
  -> Bot conversation state
  -> Optional native bridge (Android/iOS)
  -> Optional backend automation (OAuth + REST KB APIs)
```
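
The optional native bridge layer can be pictured as a small function that detects which host is running the page and passes a message to it. This is a minimal sketch, not the SDK's own bridge. The names `AndroidBridge` and `virtualAgentBridge`, the `{ event, payload }` message shape, and `forwardToNative` are hypothetical and must match whatever your mobile wrapper registers.

```typescript
// Assumption: the subset of `window` that a mobile wrapper might expose.
interface BridgeHost {
  // Hypothetical object name injected by an Android WebView.
  AndroidBridge?: { postMessage(json: string): void };
  // WKWebView exposes script message handlers under webkit.messageHandlers.
  webkit?: {
    messageHandlers?: Record<string, { postMessage(body: unknown): void } | undefined>;
  };
}

type BridgeTarget = "android" | "ios" | "none";

// Hypothetical helper: sends one event to the native host, if there is one.
function forwardToNative(
  host: BridgeHost,
  event: string,
  payload: unknown = null
): BridgeTarget {
  const message = { event, payload }; // assumed message shape

  if (host.AndroidBridge) {
    // Serialize to a string so the native side can parse it as JSON.
    host.AndroidBridge.postMessage(JSON.stringify(message));
    return "android";
  }

  // Hypothetical handler name registered by the iOS wrapper.
  const iosHandler = host.webkit?.messageHandlers?.["virtualAgentBridge"];
  if (iosHandler) {
    iosHandler.postMessage(message);
    return "ios";
  }

  // Plain web host: there is no native layer to notify.
  return "none";
}
```

Returning `"none"` instead of throwing keeps the bridge optional, so the same page can run in a browser and inside a mobile wrapper.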

## Lifecycle

1. Provision the bot flow and the campaign or entry configuration.
2. Embed the SDK snippet and provide the runtime config (`apikey`, `env`, user context).
3. Wait until the SDK is ready, then register event callbacks.
4. Start or show the engagement by calling `open` or `show`.
5. Handle SDK events (`open`, `close`, `engagement_started`, `engagement_ended`).
6. In mobile wrappers, forward bridge events (`support_handoff`, exit, URL commands).
7. End the session with `endChat` and detach the event handlers.

## Version Drift Notes

- The documentation now uses the name "Virtual Agent".
- Official sample repositories still use older names (`virtual-assistant`, `liveSDK`), which can mislead searches and make it harder to map sample code to the current documentation.
