---
name: virtual-agent/ios
description: "Zoom Virtual Agent iOS integration via WKWebView. Use for Swift/Objective-C script injection, message handlers, support_handoff relay, and URL routing policies."
user-invocable: false
triggers:
  - "virtual agent ios"
  - "wkwebview zva"
  - "support_handoff ios"
  - "zoomCampaignSdk:ready ios"
  - "wkusercontentcontroller"
---

# Zoom Virtual Agent - iOS

Official docs:
- https://developers.zoom.us/docs/virtual-agent/ios/

## Quick Links

1. [concepts/webview-lifecycle.md](concepts/webview-lifecycle.md)
2. [examples/js-bridge-patterns.md](examples/js-bridge-patterns.md)
3. [references/ios-reference-map.md](references/ios-reference-map.md)
4. [troubleshooting/common-issues.md](troubleshooting/common-issues.md)

## Integration Model

- Load the campaign URL in a `WKWebView`.
- Inject `window.zoomCampaignSdkConfig` with a `WKUserScript`.
- Register message handlers on `WKUserContentController` for the exit, common, and handoff flows.
- Decide in the navigation delegates where each URL opens: in-app, in `SFSafariViewController`, or in the system browser.
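
The loading, injection, and handler steps above can be sketched as follows. This is a minimal sketch, not Zoom's reference code. The type and helper names are hypothetical; check the sketch against the official docs.

```swift
import Foundation

// Handler names; they must match what the injected scripts post to.
enum BridgeHandler: String, CaseIterable {
    case exit = "zoomLiveSDKMessageHandler"
    case common = "commonMessageHandler"
    case handoff = "support_handoff"
}

/// Hypothetical helper: JSON-encodes the config so values are escaped in the script.
func makeConfigScript(_ config: [String: Any]) throws -> String {
    let data = try JSONSerialization.data(withJSONObject: config, options: [.sortedKeys])
    return "window.zoomCampaignSdkConfig = \(String(decoding: data, as: UTF8.self));"
}

// `support_handoff` is a window event with its payload in `detail`.
let handoffRelayScript = """
window.addEventListener('support_handoff', function (event) {
  window.webkit.messageHandlers.\(BridgeHandler.handoff.rawValue).postMessage(JSON.stringify(event.detail || {}));
});
"""

#if canImport(UIKit) && canImport(WebKit)
import UIKit
import WebKit

/// WKUserContentController retains handlers strongly; this proxy avoids a retain cycle.
final class WeakMessageHandler: NSObject, WKScriptMessageHandler {
    private weak var target: WKScriptMessageHandler?

    init(_ target: WKScriptMessageHandler) { self.target = target }

    func userContentController(_ controller: WKUserContentController,
                               didReceive message: WKScriptMessage) {
        target?.userContentController(controller, didReceive: message)
    }
}

final class AgentViewController: UIViewController, WKScriptMessageHandler {
    private let campaignURL: URL
    private let configScript: String
    var onHandoff: ((String) -> Void)?
    var onCommonMessage: ((Any) -> Void)?

    init(campaignURL: URL, configScript: String) {
        self.campaignURL = campaignURL
        self.configScript = configScript
        super.init(nibName: nil, bundle: nil)
    }

    required init?(coder: NSCoder) { fatalError("init(coder:) is not supported") }

    override func viewDidLoad() {
        super.viewDidLoad()
        let content = WKUserContentController()
        // Inject at document start so the config exists before page scripts run.
        for source in [configScript, handoffRelayScript] {
            content.addUserScript(WKUserScript(source: source,
                                               injectionTime: .atDocumentStart,
                                               forMainFrameOnly: true))
        }
        for handler in BridgeHandler.allCases {
            content.add(WeakMessageHandler(self), name: handler.rawValue)
        }
        let configuration = WKWebViewConfiguration()
        configuration.userContentController = content

        let webView = WKWebView(frame: view.bounds, configuration: configuration)
        webView.autoresizingMask = [.flexibleWidth, .flexibleHeight]
        view.addSubview(webView)
        // Load only after scripts and handlers are registered.
        webView.load(URLRequest(url: campaignURL))
    }

    func userContentController(_ controller: WKUserContentController,
                               didReceive message: WKScriptMessage) {
        guard let handler = BridgeHandler(rawValue: message.name) else { return }
        switch handler {
        case .exit:
            dismiss(animated: true) // Assumes the controller was presented modally.
        case .common:
            onCommonMessage?(message.body)
        case .handoff:
            if let json = message.body as? String { onHandoff?(json) }
        }
    }
}
#endif
```

Build the script with `try makeConfigScript(...)` and pass it to the initializer, so an encoding failure surfaces before the web view exists. The sketch relays only the handoff event; the injected script that posts to the exit and common handlers is left out.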

## Hard Guardrails

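- Register scripts and message handlers before loading the campaign URL, so they are in place before the user interacts with the page.
- If the page can trigger file downloads, handle them with the `WKDownload` APIs, which require iOS 14.5 or later.
- Keep support for the deprecated `openURL` command as a fallback only.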
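
One navigation delegate can cover URL routing and iOS 14.5+ downloads. The sketch below assumes a hypothetical host allowlist policy, hypothetical type and helper names, and a temporary directory as the download destination; adjust each to your app and the official docs.

```swift
import Foundation

enum URLRoute { case inApp, safariView, system }

/// Hypothetical policy: allowlisted hosts stay in-app, other web links use Safari view.
func route(for url: URL, inAppHosts: Set<String>) -> URLRoute {
    // SFSafariViewController accepts only http and https URLs.
    guard let scheme = url.scheme?.lowercased(), scheme == "http" || scheme == "https" else {
        return .system
    }
    if let host = url.host?.lowercased(), inAppHosts.contains(host) { return .inApp }
    return .safariView
}

#if canImport(UIKit) && canImport(WebKit)
import SafariServices
import UIKit
import WebKit

@MainActor
final class AgentNavigator: NSObject, WKNavigationDelegate {
    private let inAppHosts: Set<String>
    private weak var presenter: UIViewController?

    init(inAppHosts: Set<String>, presenter: UIViewController) {
        self.inAppHosts = inAppHosts
        self.presenter = presenter
    }

    func webView(_ webView: WKWebView,
                 decidePolicyFor action: WKNavigationAction) async -> WKNavigationActionPolicy {
        if #available(iOS 14.5, *), action.shouldPerformDownload { return .download }
        // Route only tapped links; let redirects and programmatic loads proceed.
        guard action.navigationType == .linkActivated, let url = action.request.url else {
            return .allow
        }
        // A nil targetFrame means a new-window link, which is handled manually instead.
        if route(for: url, inAppHosts: inAppHosts) == .inApp, action.targetFrame != nil {
            return .allow
        }
        handle(url, in: webView)
        return .cancel
    }

    func webView(_ webView: WKWebView,
                 decidePolicyFor response: WKNavigationResponse) async -> WKNavigationResponsePolicy {
        // Download content that the web view cannot display.
        if #available(iOS 14.5, *), !response.canShowMIMEType { return .download }
        return .allow
    }

    @available(iOS 14.5, *)
    func webView(_ webView: WKWebView, navigationAction: WKNavigationAction,
                 didBecome download: WKDownload) {
        download.delegate = self
    }

    @available(iOS 14.5, *)
    func webView(_ webView: WKWebView, navigationResponse: WKNavigationResponse,
                 didBecome download: WKDownload) {
        download.delegate = self
    }

    private func handle(_ url: URL, in webView: WKWebView) {
        switch route(for: url, inAppHosts: inAppHosts) {
        case .inApp: webView.load(URLRequest(url: url))
        case .safariView: presenter?.present(SFSafariViewController(url: url), animated: true)
        case .system: UIApplication.shared.open(url, options: [:], completionHandler: nil)
        }
    }
}

@available(iOS 14.5, *)
extension AgentNavigator: WKDownloadDelegate {
    func download(_ download: WKDownload, decideDestinationUsing response: URLResponse,
                  suggestedFilename: String) async -> URL? {
        // The destination file must not already exist, so prefix a UUID.
        FileManager.default.temporaryDirectory
            .appendingPathComponent("\(UUID().uuidString)-\(suggestedFilename)")
    }
}
#endif
```

`WKWebView.navigationDelegate` is a weak reference, so store the navigator in a property.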

## Chaining

- Product-level patterns: [../SKILL.md](../SKILL.md)
- Contact Center mobile scope: [../../contact-center/ios/SKILL.md](../../contact-center/ios/SKILL.md)
