# iOS WKWebView Lifecycle

1. Create `WKWebViewConfiguration` and `WKUserContentController`.
2. Add user scripts (`WKUserScript`) for context injection and bridge handlers.
3. Register message handlers before navigation so they exist when page scripts first post a message.
4. Push or present the webview controller with the campaign URL.
5. Process callbacks in `userContentController:didReceiveScriptMessage:` (Swift: `userContentController(_:didReceive:)`).
6. Route navigation and external links in `WKNavigationDelegate` callbacks.
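7. Remove message handlers during teardown; `WKUserContentController` retains them strongly, so a controller that registers itself leaks otherwise.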
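
The steps above can be sketched as one view controller. This is a minimal sketch: `CampaignWebViewController`, `LinkRouter`, and the "different host means external" rule are hypothetical. The handler names and injected scripts follow the iOS JS bridge patterns.

```swift
import UIKit
import WebKit

/// Hypothetical routing rule: any link to a different host is treated as external.
enum LinkRouter {
    static func isExternal(_ url: URL, campaignURL: URL) -> Bool {
        url.host != campaignURL.host
    }
}

/// Hypothetical controller that walks through the lifecycle steps.
final class CampaignWebViewController: UIViewController, WKScriptMessageHandler, WKNavigationDelegate {
    private let handlerNames = ["zoomLiveSDKMessageHandler", "commonMessageHandler", "support_handoff"]
    private let campaignURL: URL
    private let contentController = WKUserContentController()

    init(campaignURL: URL) {
        self.campaignURL = campaignURL
        super.init(nibName: nil, bundle: nil)
    }

    required init?(coder: NSCoder) {
        fatalError("init(coder:) is not supported")
    }

    override func viewDidLoad() {
        super.viewDidLoad()

        // Step 1: attach the content controller to a new configuration.
        let configuration = WKWebViewConfiguration()
        configuration.userContentController = contentController

        // Step 2: inject the bridge handlers before page scripts run.
        let source = """
        window.addEventListener('zoomCampaignSdk:ready', () => {
          if (window.zoomCampaignSdk) {
            window.zoomCampaignSdk.native = {
              exitHandler: { handle: function() { window.webkit.messageHandlers.zoomLiveSDKMessageHandler.postMessage('close_web_vc'); } },
              commonHandler: { handle: function(e) { window.webkit.messageHandlers.commonMessageHandler.postMessage(JSON.stringify(e)); } }
            };
          }
        });
        window.addEventListener('support_handoff', (e) => {
          window.webkit.messageHandlers.support_handoff.postMessage(JSON.stringify(e.detail));
        });
        """
        contentController.addUserScript(
            WKUserScript(source: source, injectionTime: .atDocumentStart, forMainFrameOnly: true)
        )

        // Step 3: register the handlers before the first load.
        for name in handlerNames {
            contentController.add(self, name: name)
        }

        // Step 4: create the webview and load the campaign URL.
        let webView = WKWebView(frame: view.bounds, configuration: configuration)
        webView.autoresizingMask = [.flexibleWidth, .flexibleHeight]
        webView.navigationDelegate = self
        view.addSubview(webView)
        webView.load(URLRequest(url: campaignURL))
    }

    // Step 5: receive messages posted by the page.
    func userContentController(_ userContentController: WKUserContentController,
                               didReceive message: WKScriptMessage) {
        guard handlerNames.contains(message.name) else { return }
        print("Bridge message:", message.body) // Replace with app-specific handling.
    }

    // Step 6: hand tapped external links to the system; allow everything else.
    func webView(_ webView: WKWebView,
                 decidePolicyFor navigationAction: WKNavigationAction) async -> WKNavigationActionPolicy {
        guard navigationAction.navigationType == .linkActivated,
              let url = navigationAction.request.url,
              LinkRouter.isExternal(url, campaignURL: campaignURL) else {
            return .allow
        }
        _ = await UIApplication.shared.open(url)
        return .cancel
    }

    // Step 7: remove the handlers once the controller is popped or dismissed.
    override func viewDidDisappear(_ animated: Bool) {
        super.viewDidDisappear(animated)
        if isMovingFromParent || isBeingDismissed || navigationController?.isBeingDismissed == true {
            for name in handlerNames {
                contentController.removeScriptMessageHandler(forName: name)
            }
        }
    }
}
```

The sketch tears down in `viewDidDisappear` rather than `deinit` because the content controller holds a strong reference to `self`, so `deinit` would not run while the handlers are still registered.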
