# iOS JS Bridge Patterns

## Inject Exit and Common Handlers

```swift
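// Attaches native callbacks to the SDK once it fires `zoomCampaignSdk:ready`.
// Both message handler names must be registered on the WKUserContentController;
// otherwise the `postMessage` calls throw a TypeError in the page.
let exitHandlerScript = """
window.addEventListener('zoomCampaignSdk:ready', () => {
  if (window.zoomCampaignSdk) {
    window.zoomCampaignSdk.native = {
      // Asks native code to close the web view controller.
      exitHandler: { handle: function() { window.webkit.messageHandlers.zoomLiveSDKMessageHandler.postMessage('close_web_vc'); } },
      // Forwards the event to native code as a JSON string.
      commonHandler: { handle: function(e) { window.webkit.messageHandlers.commonMessageHandler.postMessage(JSON.stringify(e)); } }
    };
  }
});
"""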
```
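
The script only defines the web side of the bridge. A minimal sketch of the native side: inject the script at document start so the listener exists before the ready event fires, then register both handler names. `BridgeEvent`, `bridgeEvent`, `BridgeMessageHandler`, and `makeBridgeConfiguration` are hypothetical names for illustration.

```swift
import Foundation

/// Hypothetical event type for messages posted by `exitHandlerScript`.
enum BridgeEvent: Equatable {
    case exit
    case common(json: String)
}

/// Hypothetical helper: maps a handler name and body to an event, or nil if unrecognized.
func bridgeEvent(name: String, body: Any) -> BridgeEvent? {
    guard let text = body as? String else { return nil }
    switch name {
    case "zoomLiveSDKMessageHandler" where text == "close_web_vc":
        return .exit
    case "commonMessageHandler":
        return .common(json: text)
    default:
        return nil
    }
}

#if canImport(WebKit)
import WebKit

/// Hypothetical handler that forwards recognized messages to a closure.
@MainActor
final class BridgeMessageHandler: NSObject, WKScriptMessageHandler {
    private let onEvent: (BridgeEvent) -> Void

    init(onEvent: @escaping (BridgeEvent) -> Void) {
        self.onEvent = onEvent
        super.init()
    }

    func userContentController(_ userContentController: WKUserContentController,
                               didReceive message: WKScriptMessage) {
        if let event = bridgeEvent(name: message.name, body: message.body) {
            onEvent(event)
        }
    }
}

/// Hypothetical helper: builds a configuration with the script and both handlers installed.
@MainActor
func makeBridgeConfiguration(script: String,
                             handler: BridgeMessageHandler) -> WKWebViewConfiguration {
    let controller = WKUserContentController()
    controller.addUserScript(WKUserScript(source: script,
                                          injectionTime: .atDocumentStart,
                                          forMainFrameOnly: false))
    controller.add(handler, name: "zoomLiveSDKMessageHandler")
    controller.add(handler, name: "commonMessageHandler")

    let configuration = WKWebViewConfiguration()
    configuration.userContentController = controller
    return configuration
}
#endif
```

`WKUserContentController` retains its handlers strongly, so capture the view controller with `[weak self]` in `onEvent` to avoid a retain cycle.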

## Inject Support Handoff

```swift
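// Forwards the event's `detail` payload to native code as a JSON string.
// Requires a message handler registered under the name `support_handoff`.
let handoffScript = """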
window.addEventListener('support_handoff', (e) => {
  window.webkit.messageHandlers.support_handoff.postMessage(JSON.stringify(e.detail));
});
"""
```
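
On the native side, the payload arrives as a string and needs decoding. A minimal sketch; the shape of `e.detail` is not specified here, so it is decoded into an untyped value. `parseHandoffDetail`, `HandoffMessageHandler`, and `installHandoff` are hypothetical names.

```swift
import Foundation

/// Hypothetical helper: decodes the JSON string posted by `handoffScript`.
/// A body that is not a JSON string returns nil.
func parseHandoffDetail(_ body: Any) -> Any? {
    guard let json = body as? String, let data = json.data(using: .utf8) else { return nil }
    return try? JSONSerialization.jsonObject(with: data, options: [.fragmentsAllowed])
}

#if canImport(WebKit)
import WebKit

/// Hypothetical handler that passes decoded handoff payloads to a closure.
@MainActor
final class HandoffMessageHandler: NSObject, WKScriptMessageHandler {
    private let onHandoff: (Any) -> Void

    init(onHandoff: @escaping (Any) -> Void) {
        self.onHandoff = onHandoff
        super.init()
    }

    func userContentController(_ userContentController: WKUserContentController,
                               didReceive message: WKScriptMessage) {
        guard let detail = parseHandoffDetail(message.body) else { return }
        onHandoff(detail)
    }
}

/// Hypothetical helper: installs the script and its handler before the page loads.
@MainActor
func installHandoff(script: String,
                    handler: HandoffMessageHandler,
                    on controller: WKUserContentController) {
    controller.addUserScript(WKUserScript(source: script,
                                          injectionTime: .atDocumentStart,
                                          forMainFrameOnly: false))
    controller.add(handler, name: "support_handoff")
}
#endif
```

Any script running in the page can post to a registered handler, so validate the decoded value before acting on it.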

## URL Handling Policy

- `WKNavigationActionPolicyAllow` for trusted in-app routes.
- `UIApplication.openURL` for system-browser policy.
- Optional in-app browser route (for example `SFSafariViewController`).
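
One way to sketch this policy, assuming "trusted" means an HTTPS URL whose host is on an app-supplied allowlist and that subframe loads are left alone. `URLRoute`, `route(for:trustedHosts:preferInAppBrowser:)`, and `NavigationPolicyDelegate` are hypothetical names.

```swift
import Foundation

/// Hypothetical destinations matching the three policy options.
enum URLRoute {
    case webView, system, inAppBrowser
}

/// Hypothetical helper. Assumption: trusted = HTTPS + exact match on a lowercase host allowlist.
func route(for url: URL, trustedHosts: Set<String>, preferInAppBrowser: Bool) -> URLRoute {
    switch url.scheme?.lowercased() {
    case "about":
        // Keeps about:blank inside the web view.
        return .webView
    case "https" where trustedHosts.contains(url.host?.lowercased() ?? ""):
        return .webView
    case "http", "https":
        return preferInAppBrowser ? .inAppBrowser : .system
    default:
        // SFSafariViewController only accepts http(s); tel:, mailto:, etc. go to the system.
        return .system
    }
}

#if canImport(UIKit)
import SafariServices
import UIKit
import WebKit

/// Hypothetical delegate that applies the routing decision to each navigation.
@MainActor
final class NavigationPolicyDelegate: NSObject, WKNavigationDelegate {
    private weak var presenter: UIViewController?
    private let trustedHosts: Set<String>
    private let preferInAppBrowser: Bool

    init(presenter: UIViewController, trustedHosts: Set<String>, preferInAppBrowser: Bool) {
        self.presenter = presenter
        self.trustedHosts = trustedHosts
        self.preferInAppBrowser = preferInAppBrowser
        super.init()
    }

    func webView(_ webView: WKWebView,
                 decidePolicyFor navigationAction: WKNavigationAction) async -> WKNavigationActionPolicy {
        // Assumption: iframe loads are not subject to the policy.
        if navigationAction.targetFrame?.isMainFrame == false { return .allow }
        guard let url = navigationAction.request.url else { return .cancel }

        switch route(for: url, trustedHosts: trustedHosts, preferInAppBrowser: preferInAppBrowser) {
        case .webView:
            // A nil target frame is a new-window request; load it in this web view instead.
            if navigationAction.targetFrame == nil {
                webView.load(navigationAction.request)
                return .cancel
            }
            return .allow
        case .system:
            UIApplication.shared.open(url, options: [:], completionHandler: nil)
            return .cancel
        case .inAppBrowser:
            presenter?.present(SFSafariViewController(url: url), animated: true)
            return .cancel
        }
    }
}
#endif
```

`WKWebView.navigationDelegate` is a weak reference, so keep the delegate alive in a property of the hosting view controller.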
