# iOS Reference Map

## Core Docs

- Get started: https://developers.zoom.us/docs/virtual-agent/ios/get-started/
- Integration scenarios: https://developers.zoom.us/docs/virtual-agent/ios/integration-scenarios/
- JavaScript events: https://developers.zoom.us/docs/virtual-agent/ios/javascript-events/
- Resources: https://developers.zoom.us/docs/virtual-agent/ios/resources/

## Observed Sample Patterns

- The Objective-C and Swift sample variants expose equivalent bridge behavior.
- Message-handler constants in the sample code still use legacy naming.
- URL routing policy is split across two paths: delegate interception and message-handler command processing.
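
The routing split can be sketched from the web side of the bridge. This is a minimal sketch for content hosted in a `WKWebView`, where navigation and external links are routed in WKNavigation delegate callbacks. The `{"cmd":"openURL","value":"..."}` command is the legacy contract that the samples mark as deprecated, so it is kept as a fallback only. The handler name is a placeholder and the `openUrl` helper is this sketch's own, so copy the real constants from the sample code.

```typescript
// Shape WebKit exposes under window.webkit.messageHandlers for each name
// the native app registers on its WKUserContentController.
interface ScriptMessageHandler {
  postMessage(body: unknown): void;
}

type MessageHandlers = Record<string, ScriptMessageHandler | undefined>;
type Route = "message-handler" | "navigation-delegate";

// Placeholder: it must match the string registered on the native side,
// even when that string uses legacy naming.
const COMMAND_HANDLER = "YOUR_HANDLER_NAME";

// Example helper: sends a URL down exactly one of the two routing paths
// and reports which path was used.
function openUrl(
  url: string,
  handlers: MessageHandlers | undefined,
  navigate: (url: string) => void,
  useLegacyCommand = false,
): Route {
  const handler = handlers?.[COMMAND_HANDLER];
  if (useLegacyCommand && handler) {
    // Fallback path: post the deprecated openURL command for native code to process.
    handler.postMessage(JSON.stringify({ cmd: "openURL", value: url }));
    return "message-handler";
  }
  // Preferred path: start a normal navigation, which the native
  // WKNavigationDelegate can allow or cancel.
  navigate(url);
  return "navigation-delegate";
}
```

In a page, a call might look like `openUrl(link, (window as any).webkit?.messageHandlers, (u) => window.location.assign(u))`. Because a URL can reach native code through either path, it is usually worth applying the same allow or deny rules in both places.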
