# iOS Common Issues

## Message Handlers Not Triggering

- Register each `WKUserScript` and script message handler on the `WKUserContentController` before the page starts loading.
- Verify that each handler name exactly matches (including case) the name the injected JS references.
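A minimal sketch of both checks, using two handlers, `zoomLiveSDKMessageHandler` and `commonMessageHandler`. `AgentHandlers`, `bootstrapScript`, `AgentBridge`, and `makeWebView` are hypothetical names, not Zoom SDK identifiers. One list drives both the native registration and the injected JS, and the load starts last.

```swift
import Foundation

enum AgentHandlers {
    // These names must match the ones your injected JS actually uses.
    static let names = ["zoomLiveSDKMessageHandler", "commonMessageHandler"]
}

/// Builds JS that posts "ready" to each named handler as a wiring check.
func bootstrapScript(for names: [String]) -> String {
    names.map { "window.webkit.messageHandlers.\($0).postMessage('ready');" }
        .joined(separator: "\n")
}

#if canImport(UIKit)
import WebKit

/// Hypothetical receiver that logs every message it gets from the page.
@MainActor
final class AgentBridge: NSObject, WKScriptMessageHandler {
    func userContentController(_ userContentController: WKUserContentController,
                               didReceive message: WKScriptMessage) {
        print("\(message.name): \(message.body)")
    }
}

@MainActor
func makeWebView(loading url: URL) -> WKWebView {
    let controller = WKUserContentController()
    let bridge = AgentBridge()

    // 1. Register handlers from the shared list.
    for name in AgentHandlers.names {
        controller.add(bridge, name: name)
    }
    // 2. Inject the script built from the same list.
    controller.addUserScript(WKUserScript(source: bootstrapScript(for: AgentHandlers.names),
                                          injectionTime: .atDocumentStart,
                                          forMainFrameOnly: true))

    let configuration = WKWebViewConfiguration()
    configuration.userContentController = controller
    let webView = WKWebView(frame: .zero, configuration: configuration)

    // 3. Load only after registration is complete.
    webView.load(URLRequest(url: url))
    return webView
}
#endif
```

`add(_:name:)` keeps a strong reference to the handler, so a separate bridge object helps avoid a retain cycle with the view controller that owns the web view.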

## URL Opens Unexpectedly

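- Branch explicitly in `decidePolicyForNavigationAction` between URLs that stay in the web view and URLs that open externally.
- Handle `_blank` links and `window.open` calls as a separate case from same-window navigation, since they request a new window.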
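One way to sketch this branching in Swift, where the method is spelled `webView(_:decidePolicyFor:)`. The single allowed host and the choice to send new-window requests to the system are assumptions; `LinkRoute`, `route`, `LinkRouter`, and `allowedHost` are hypothetical names.

```swift
import Foundation

enum LinkRoute { case inWebView, external }

/// Assumed policy: keep `about:` pages and the allowed host in the web view.
func route(for url: URL, allowedHost: String) -> LinkRoute {
    if url.scheme == "about" { return .inWebView }
    return url.host == allowedHost ? .inWebView : .external
}

#if canImport(UIKit)
import UIKit
import WebKit

@MainActor
final class LinkRouter: NSObject, WKNavigationDelegate, WKUIDelegate {
    private let allowedHost: String // Hypothetical: the host serving your page.

    init(allowedHost: String) { self.allowedHost = allowedHost }

    // Same-window navigation.
    func webView(_ webView: WKWebView,
                 decidePolicyFor navigationAction: WKNavigationAction) async -> WKNavigationActionPolicy {
        // Allow subframe loads and new-window requests (nil targetFrame);
        // the latter continue to createWebViewWith.
        guard navigationAction.targetFrame?.isMainFrame == true,
              let url = navigationAction.request.url else { return .allow }

        switch route(for: url, allowedHost: allowedHost) {
        case .inWebView:
            return .allow
        case .external:
            UIApplication.shared.open(url, options: [:], completionHandler: nil)
            return .cancel
        }
    }

    // `_blank` links and `window.open` calls.
    func webView(_ webView: WKWebView,
                 createWebViewWith configuration: WKWebViewConfiguration,
                 for navigationAction: WKNavigationAction,
                 windowFeatures: WKWindowFeatures) -> WKWebView? {
        if let url = navigationAction.request.url {
            UIApplication.shared.open(url, options: [:], completionHandler: nil)
        }
        return nil // Do not create a second web view.
    }
}
#endif
```

Assign the router to both `navigationDelegate` and `uiDelegate`, and keep your own strong reference to it, because both properties are weak.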

## Deprecated `openURL` Command Drift

- Treat the deprecated `openURL` command as a fallback only.
- Prefer DOM links and `window.open` with delegate-driven routing.
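If the fallback has to stay, a minimal sketch is to validate the message before opening anything. The payload is the legacy `{"cmd":"openURL","value":"..."}` command, which the common handler bridge posts as a JSON string; `fallbackURL` and `LegacyCommandHandler` are hypothetical names.

```swift
import Foundation

/// Returns a web URL from a legacy `openURL` message, or nil for anything else.
/// Payload (JSON string): {"cmd":"openURL","value":"https://..."}.
func fallbackURL(from body: Any) -> URL? {
    guard let json = body as? String,
          let data = json.data(using: .utf8),
          let payload = (try? JSONSerialization.jsonObject(with: data)) as? [String: Any],
          (payload["cmd"] as? String) == "openURL",
          let raw = payload["value"] as? String,
          let url = URL(string: raw),
          let scheme = url.scheme?.lowercased(),
          scheme == "http" || scheme == "https" else { return nil }
    return url
}

#if canImport(UIKit)
import UIKit
import WebKit

@MainActor
final class LegacyCommandHandler: NSObject, WKScriptMessageHandler {
    func userContentController(_ userContentController: WKUserContentController,
                               didReceive message: WKScriptMessage) {
        // Ignore unknown commands and non-web schemes.
        guard let url = fallbackURL(from: message.body) else { return }
        UIApplication.shared.open(url, options: [:], completionHandler: nil)
    }
}
#endif
```

Keeping the legacy path in one small handler makes it easy to remove once all links go through the delegates.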

## File Download Inconsistency

- Native `WKWebView` downloads (the `WKDownload` API) require iOS 14.5 or later, so gate download handling behind an availability check.
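A minimal sketch of the iOS 14.5+ path using WebKit's `WKDownload` API. Saving to a temporary folder and downloading any response WebKit cannot display are assumptions; `makeDestination` and `DownloadCoordinator` are hypothetical names.

```swift
import Foundation

/// Creates a fresh folder and returns a file URL inside it that does not exist yet.
func makeDestination(for filename: String) throws -> URL {
    // Assumed location: a unique subfolder of the temporary directory.
    let folder = FileManager.default.temporaryDirectory
        .appendingPathComponent(UUID().uuidString, isDirectory: true)
    try FileManager.default.createDirectory(at: folder, withIntermediateDirectories: true)
    return folder.appendingPathComponent(filename)
}

#if canImport(UIKit)
import WebKit

@available(iOS 14.5, *)
@MainActor
final class DownloadCoordinator: NSObject, WKNavigationDelegate, WKDownloadDelegate {
    // Navigations the page marks as downloads, such as links with a `download` attribute.
    func webView(_ webView: WKWebView,
                 decidePolicyFor navigationAction: WKNavigationAction) async -> WKNavigationActionPolicy {
        navigationAction.shouldPerformDownload ? .download : .allow
    }

    // Responses whose MIME type WebKit cannot display.
    func webView(_ webView: WKWebView,
                 decidePolicyFor navigationResponse: WKNavigationResponse) async -> WKNavigationResponsePolicy {
        navigationResponse.canShowMIMEType ? .allow : .download
    }

    // Attach the download delegate on both entry points.
    func webView(_ webView: WKWebView, navigationAction: WKNavigationAction,
                 didBecome download: WKDownload) {
        download.delegate = self
    }

    func webView(_ webView: WKWebView, navigationResponse: WKNavigationResponse,
                 didBecome download: WKDownload) {
        download.delegate = self
    }

    // Returning nil cancels the download.
    func download(_ download: WKDownload, decideDestinationUsing response: URLResponse,
                  suggestedFilename: String) async -> URL? {
        try? makeDestination(for: suggestedFilename)
    }
}
#endif
```

WebKit expects the destination folder to exist and the file itself not to exist, which is why each download gets its own folder. Create the coordinator inside `if #available(iOS 14.5, *)` when the app supports earlier versions.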
