# Environment Variables

## Web Embed Runtime

- `ZVA_API_KEY`: Virtual Agent API key for the campaign SDK script.
- `ZVA_ENV`: Deployment region (`us01` or `eu01`).
- `ZVA_CAMPAIGN_ID`: Optional campaign identifier, used when switching campaigns programmatically.
- `ZVA_ENTRY_ID`: Optional entry ID, used when embedding without campaign mode.
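
A minimal sketch of loading these variables before rendering the embed, so that a missing key or a mistyped region fails at startup. It assumes `ZVA_API_KEY` and `ZVA_ENV` are required because they are not marked optional. `EmbedConfig` and `load_embed_config` are hypothetical names, not part of any Zoom SDK.

```python
import os
from dataclasses import dataclass
from typing import Mapping, Optional

# Regions listed for ZVA_ENV.
VALID_REGIONS = ("us01", "eu01")


@dataclass(frozen=True)
class EmbedConfig:
    """Hypothetical container for the web embed settings."""

    api_key: str
    env: str
    campaign_id: Optional[str]
    entry_id: Optional[str]


def load_embed_config(environ: Mapping[str, str] = os.environ) -> EmbedConfig:
    """Hypothetical helper: read and validate the ZVA_* embed variables."""
    # Assumption: the API key and region are required.
    api_key = environ.get("ZVA_API_KEY")
    if not api_key:
        raise ValueError("ZVA_API_KEY is not set")

    env = environ.get("ZVA_ENV", "")
    if env not in VALID_REGIONS:
        raise ValueError(f"ZVA_ENV must be one of {VALID_REGIONS}, got {env!r}")

    # Treat empty strings as unset for the optional IDs.
    return EmbedConfig(
        api_key=api_key,
        env=env,
        campaign_id=environ.get("ZVA_CAMPAIGN_ID") or None,
        entry_id=environ.get("ZVA_ENTRY_ID") or None,
    )
```

Call `load_embed_config()` with no arguments to read the process environment, or pass a plain dictionary in tests.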

## Knowledge Base API Automation

- `ZOOM_ACCOUNT_ID`: Account ID for the Server-to-Server (S2S) OAuth app.
- `ZOOM_CLIENT_ID`: S2S OAuth client ID.
- `ZOOM_CLIENT_SECRET`: S2S OAuth client secret.
- `ZOOM_ACCESS_TOKEN`: Runtime bearer token (short-lived).
- `ZVA_KB_ID`: Knowledge base ID for custom API sync.
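
A minimal sketch of how the account ID, client ID, and client secret can be exchanged for the short-lived value stored in `ZOOM_ACCESS_TOKEN`. The token URL, the `account_credentials` grant type, and the `access_token` response field are assumptions to verify against Zoom's Server-to-Server OAuth documentation. `build_token_request` and `fetch_access_token` are hypothetical helpers.

```python
import base64
import json
import os
import urllib.parse
import urllib.request
from typing import Mapping

# Assumption: Zoom's OAuth token endpoint; confirm against the official docs.
TOKEN_URL = "https://zoom.us/oauth/token"


def build_token_request(
    environ: Mapping[str, str] = os.environ,
) -> urllib.request.Request:
    """Hypothetical helper: build the token request without sending it."""
    # HTTP Basic credentials are base64("client_id:client_secret").
    pair = f"{environ['ZOOM_CLIENT_ID']}:{environ['ZOOM_CLIENT_SECRET']}"
    basic = base64.b64encode(pair.encode("utf-8")).decode("ascii")

    # Assumption: grant type and parameter names for S2S OAuth.
    body = urllib.parse.urlencode(
        {
            "grant_type": "account_credentials",
            "account_id": environ["ZOOM_ACCOUNT_ID"],
        }
    ).encode("ascii")

    return urllib.request.Request(
        TOKEN_URL,
        data=body,
        headers={
            "Authorization": f"Basic {basic}",
            "Content-Type": "application/x-www-form-urlencoded",
        },
        method="POST",
    )


def fetch_access_token(environ: Mapping[str, str] = os.environ) -> str:
    """Hypothetical helper: send the request and return the bearer token."""
    with urllib.request.urlopen(build_token_request(environ), timeout=10) as resp:
        # Assumption: the JSON response carries the token in "access_token".
        return json.load(resp)["access_token"]
```

Because the token is short-lived, a sync job would typically call `fetch_access_token()` at the start of each run instead of committing a token to a `.env` file.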

## Where to Find Keys

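1. OAuth app credentials (`ZOOM_ACCOUNT_ID`, `ZOOM_CLIENT_ID`, `ZOOM_CLIENT_SECRET`): the Server-to-Server OAuth app in Zoom Marketplace.
2. Virtual Agent campaign and entry settings: AI Management in the Zoom admin portal.
3. Knowledge base ID (`ZVA_KB_ID`): Knowledge Base settings in AI Management.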
