# Samples Validation

Validated repositories:
- https://github.com/zoom/virtual-assistant-android-sample
- https://github.com/zoom/virtual-assistant-iOS-sample

Latest commit observed in each repository during validation:
- Android sample: `faab2b6` (2024-10-16); the commit message references the `OpenUrl` deprecation.
- iOS sample: `dd31e95` (2024-10-16); the commit message references an update to the URL opening method.

## Confirmed Relevant Patterns

- Native bridge registration is gated on the `zoomCampaignSdk:ready` event.
- The bridge contract is exposed through `window.zoomCampaignSdk.native.exitHandler` and `window.zoomCampaignSdk.native.commonHandler`.
- The `support_handoff` event is forwarded from JavaScript to native code.
- The WebView URL policy splits navigation between in-app browsing and the system browser.
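
These patterns can be sketched together as follows. This is a minimal sketch, not code from the samples. Only the two event names and the `native.exitHandler` / `native.commonHandler` paths come from the notes above. The following are assumptions to check against the samples: the `handle` method on each handler, both events being dispatched on the window, the `event.detail` payload, and the host allowlist policy. The helpers `installNativeBridge`, `postToNative`, and `chooseUrlTarget` are hypothetical.

```javascript
// Hypothetical helper. `win` is the WebView's window object, and
// `postToNative(type, payload)` stands in for the platform-specific transport.
function installNativeBridge(win, postToNative) {
  // Register the handlers only after the SDK signals that it is ready.
  win.addEventListener("zoomCampaignSdk:ready", () => {
    if (!win.zoomCampaignSdk) return;
    // Assumption: each handler is an object with a `handle` method.
    win.zoomCampaignSdk.native = {
      exitHandler: { handle: () => postToNative("exit", null) },
      commonHandler: {
        handle: (payload) => postToNative("common", JSON.stringify(payload)),
      },
    };
  });

  // Assumption: the handoff data, if any, is carried in `event.detail`.
  win.addEventListener("support_handoff", (event) => {
    const detail = event.detail === undefined ? null : event.detail;
    postToNative("support_handoff", JSON.stringify(detail));
  });
}

// Hypothetical URL policy: allowlisted hosts stay in the WebView, other web
// links go to the system browser, and anything else is blocked.
function chooseUrlTarget(rawUrl, inAppHosts) {
  let url;
  try {
    url = new URL(rawUrl);
  } catch (err) {
    return "block"; // Not a parseable absolute URL.
  }
  if (url.protocol !== "https:" && url.protocol !== "http:") return "block";
  return inAppHosts.includes(url.hostname) ? "in-app" : "system-browser";
}
```

Passing `win` and `postToNative` as parameters keeps the script platform-neutral, so only the transport differs between Android and iOS. The URL decision appears in JavaScript for brevity; a real app would likely make it in the native navigation callback.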

## Contradictions and Caveats

- The samples still document the legacy command contract (`{"cmd":"openURL","value":"..."}`) while marking it as deprecated.
- Sample class names use "LiveSDK" and "Virtual Assistant", while the docs use "Virtual Agent".
- Treat the sample repos as a source of implementation patterns, not as the canonical source for naming.
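
If an integration still has to accept the deprecated `openURL` command, one option is to isolate it in a small parser. This minimal sketch assumes the message arrives as a JSON string and that `value` holds the URL as a string; the function name `parseLegacyOpenUrl` is hypothetical and is not part of the SDK or the samples.

```javascript
// Hypothetical compatibility shim for the deprecated command contract.
// Returns the `value` string, or null if the message is not a legacy openURL command.
function parseLegacyOpenUrl(message) {
  let parsed;
  try {
    parsed = JSON.parse(message); // Assumption: the message is a JSON string.
  } catch (err) {
    return null; // Malformed JSON is ignored instead of throwing.
  }
  if (parsed === null || typeof parsed !== "object") return null;
  // The command name is matched case-sensitively, as written in the contract.
  if (parsed.cmd !== "openURL") return null;
  // Assumption: `value` carries the URL as a string.
  return typeof parsed.value === "string" ? parsed.value : null;
}
```

Keeping the legacy path in one function makes it easy to remove later. The returned string is unvalidated, so it should still pass through the app's URL policy before anything is opened.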
