# Versioning and Drift

## Naming Drift

- Current docs and product naming: **Virtual Agent**.
- Sample repos still use legacy names: **virtual-assistant**, **liveSDK**, `ZMLiveSDKWebviewController`.
- Integration code should follow the behavior described in the current docs and map legacy symbol names from the samples onto current terminology.
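
One way to keep legacy names confined to that mapping is to flag them when they appear elsewhere in copied sample code. A minimal sketch, assuming case-sensitive substring matching is enough; `LEGACY_TERMS` and `findLegacyTerms` are hypothetical names, not part of the SDK.

```javascript
// Legacy names still present in the sample repos.
const LEGACY_TERMS = ["virtual-assistant", "liveSDK", "ZMLiveSDKWebviewController"];

// Hypothetical helper: lists each legacy term found in the text,
// along with the 1-based line it appears on.
// Assumption: case-sensitive substring matching is sufficient.
function findLegacyTerms(sourceText) {
  const hits = [];
  sourceText.split("\n").forEach((text, index) => {
    for (const term of LEGACY_TERMS) {
      if (text.includes(term)) {
        hits.push({ term, line: index + 1 });
      }
    }
  });
  return hits;
}
```

A hit is a prompt to review the line rather than rename it automatically, since some legacy symbols may still be needed for the sample code to build.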

## Deprecated or Legacy Patterns

- The `openURL` JSON command payload is marked as deprecated in 2024 sample code comments.
- Preferred URL launch patterns:
  - DOM anchor links with `target="_blank"`.
  - `window.open()` called from the page's JavaScript context.
  - Native URL interception in WebView delegates.
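
The two web-side patterns can be sketched with standard DOM APIs. A minimal sketch, assuming only `http` and `https` links should be opened; `toWebUrl`, `createExternalLink`, and `openExternalUrl` are hypothetical helpers, and `document` and `window` are passed in as arguments so the helpers can be tested outside a browser.

```javascript
// Hypothetical helper. Assumption: only http(s) URLs are allowed.
function toWebUrl(rawUrl) {
  const url = new URL(rawUrl); // throws a TypeError on malformed input
  if (url.protocol !== "https:" && url.protocol !== "http:") {
    throw new Error(`Blocked URL scheme: ${url.protocol}`);
  }
  return url.href;
}

// Hypothetical helper for the DOM anchor pattern (target="_blank").
function createExternalLink(doc, rawUrl, label) {
  const anchor = doc.createElement("a");
  anchor.href = toWebUrl(rawUrl);
  anchor.target = "_blank";
  anchor.rel = "noopener noreferrer"; // opened page gets no window.opener or Referer
  anchor.textContent = label;
  return anchor;
}

// Hypothetical helper for the window.open() pattern.
function openExternalUrl(win, rawUrl) {
  // With "noopener", window.open() returns null, so the result is not used.
  win.open(toWebUrl(rawUrl), "_blank", "noopener,noreferrer");
}
```

Inside a WebView, both patterns typically reach the host app as navigation or new-window requests, so the native delegate still has to handle them for the link to open.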

## Stability Strategy

- Put SDK calls behind a readiness gate so none run before the SDK has finished initializing.
- Centralize bridge constants so a command or event rename only touches one place.
- Keep a fallback path for legacy keys only where backward compatibility is required.
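
These three practices can be combined in one small bridge module. A minimal sketch: `cmd` is the key in the legacy `{"cmd":"openURL","value":"..."}` JSON payload from the samples, and `createReadinessGate`, `readCommand`, and `allowLegacyKeys` are the sketch's own helper names.

```javascript
// Centralized bridge constants. "cmd" is the key in the legacy command payload.
const BRIDGE = Object.freeze({
  legacyCommandKey: "cmd",
});

// Hypothetical readiness gate: queues calls until markReady() is invoked,
// then runs the queued calls in order and lets later calls run immediately.
function createReadinessGate() {
  let ready = false;
  const pending = [];
  return {
    run(call) {
      if (ready) {
        call();
      } else {
        pending.push(call);
      }
    },
    markReady() {
      ready = true;
      pending.splice(0).forEach((call) => call()); // drain the queue once
    },
  };
}

// Hypothetical reader: takes a parsed JSON payload and falls back to the
// legacy key only when the caller opts in.
function readCommand(message, { allowLegacyKeys = false } = {}) {
  if (allowLegacyKeys && BRIDGE.legacyCommandKey in message) {
    return message[BRIDGE.legacyCommandKey];
  }
  return undefined;
}
```

Call `markReady()` from whichever readiness signal your SDK version exposes. Keeping the fallback opt-in makes the remaining legacy call sites easy to find and remove later.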
