# High-Level Scenarios

## 1. Website Campaign Entry

- Use the campaign embed snippet so initial bot routing can change without a code redeploy.
- Call `show()`, `hide()`, `open()`, and `close()` to control page-specific behavior.
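
Page-specific behavior can be sketched as a small route-to-mode table. This is a minimal sketch, assuming the four methods take no arguments, that `show()`/`hide()` toggle the widget's visibility, and that `open()`/`close()` toggle the chat window. The `CampaignWidget` interface, the mode names, the paths, and both helpers are hypothetical.

```typescript
// Assumed shape of the object exposed by the embed snippet.
interface CampaignWidget {
  show(): void;
  hide(): void;
  open(): void;
  close(): void;
}

// Hypothetical page modes.
type PageMode = "hidden" | "launcher" | "autoOpen";

// Hypothetical rules; the first matching prefix wins.
const PAGE_RULES: Array<{ prefix: string; mode: PageMode }> = [
  { prefix: "/checkout", mode: "hidden" },
  { prefix: "/support", mode: "autoOpen" },
];

// Match whole path segments so "/supported" does not match "/support".
function modeForPath(path: string): PageMode {
  const rule = PAGE_RULES.find(
    (r) => path === r.prefix || path.startsWith(r.prefix + "/"),
  );
  return rule ? rule.mode : "launcher";
}

// Apply the mode for the given path and return it.
function applyPageMode(widget: CampaignWidget, path: string): PageMode {
  const mode = modeForPath(path);
  switch (mode) {
    case "hidden":
      widget.close();
      widget.hide();
      break;
    case "autoOpen":
      widget.show();
      widget.open();
      break;
    case "launcher":
      // No close() here, so an open chat window stays open across pages.
      widget.show();
      break;
  }
  return mode;
}
```

In a single-page app, `applyPageMode` would run on every route change, once the widget has finished loading.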

## 2. Native Mobile Wrapper (Android/iOS)

- Load the campaign URL in an Android `WebView` or an iOS `WKWebView`.
- Inject customer context (`language`, name, profile fields) into the hosted page.
- Route exit and handoff messages from the page into native app state.
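
The two directions of the bridge can be sketched as a script builder (native to page) and a state transition (page to native). This sketch shows the logic only; a real wrapper would implement it in the platform language. Context is injected through `window.zoomCampaignSdkConfig`, and messages reach native code through the `exitHandler`, `commonHandler`, and `support_handoff` callbacks. The screen names are placeholders.

```typescript
// Context based on the fields listed for this scenario.
interface CustomerContext {
  language: string;
  [field: string]: string; // name and profile fields
}

// Build a script for the web view to evaluate.
// JSON.stringify escapes quotes, so customer input cannot break out of the literal.
function buildContextScript(ctx: CustomerContext): string {
  const json = JSON.stringify(ctx)
    // Older JS engines reject raw line and paragraph separators in string literals.
    .replace(/\u2028/g, "\\u2028")
    .replace(/\u2029/g, "\\u2029");
  return `window.zoomCampaignSdkConfig = ${json};`;
}

// Hypothetical native screens.
type AppScreen = "chat" | "home" | "liveSupport";

// Map the bridge callback that fired to the next screen; ignore anything unrecognized.
function nextScreen(current: AppScreen, callback: string, rawMessage = ""): AppScreen {
  switch (callback) {
    case "exitHandler":
      return "home";
    case "support_handoff":
      try {
        JSON.parse(rawMessage); // relayed as JSON.stringify(e.detail)
      } catch {
        return current; // malformed JSON
      }
      return "liveSupport";
    default:
      return current;
  }
}
```

Treating bridge messages as untrusted input keeps a malformed or unexpected message from changing app state.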

## 3. Bot-to-Agent Escalation

- Listen for the `support_handoff` message and capture its payload.
- Persist the payload to your backend for CRM/ticket enrichment.
- Route the customer into the live support workflow.
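
The persist-then-route sequence can be sketched as a handler with injected dependencies. The three dependency functions are placeholders for the host application's own code; how the handler subscribes to `support_handoff` depends on the host and is left out.

```typescript
// The payload is passed through as received.
type HandoffPayload = Record<string, unknown>;

// Hypothetical dependencies supplied by the host application.
interface HandoffDeps {
  persist(payload: HandoffPayload): Promise<void>;
  queueRetry(payload: HandoffPayload): void;
  routeToAgent(payload: HandoffPayload): void;
}

function createHandoffHandler(deps: HandoffDeps) {
  return async (payload: HandoffPayload): Promise<void> => {
    try {
      await deps.persist(payload);
    } catch {
      // A failed write is deferred instead of blocking the customer.
      deps.queueRetry(payload);
    }

    deps.routeToAgent(payload);
  };
}
```

Routing waits on `persist`, so that call should enforce its own timeout.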

## 4. URL Navigation Governance

- Open trusted links inside the app.
- Send external links to the system browser when policy requires it.
- Handle `target="_blank"` and `window.open` explicitly.
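
One way to keep these rules consistent is a single decision function used for both ordinary navigation and new-window requests. This is a sketch under an assumed policy: HTTPS links on an allowlisted host stay in the app, other web links go to the system browser, and every other scheme is blocked. The allowlist and the decision names are hypothetical.

```typescript
// Hypothetical decision values.
type NavigationDecision = "inApp" | "systemBrowser" | "block";

// Hypothetical allowlist; subdomains of these hosts are also trusted.
const TRUSTED_HOSTS = ["example.com"];

// The leading dot keeps "evil-example.com" from matching "example.com".
function isTrustedHost(hostname: string): boolean {
  return TRUSTED_HOSTS.some(
    (host) => hostname === host || hostname.endsWith("." + host),
  );
}

function decideNavigation(target: string, pageUrl: string): NavigationDecision {
  let url: URL;
  try {
    // Resolve relative targets such as window.open("/help") against the page.
    url = new URL(target, pageUrl);
  } catch {
    return "block"; // unparseable URL
  }

  if (url.protocol === "https:" && isTrustedHost(url.hostname)) return "inApp";
  if (url.protocol === "https:" || url.protocol === "http:") {
    return "systemBrowser";
  }
  return "block"; // javascript:, file:, custom schemes, and so on
}
```

New-window requests reach the native layer through separate hooks: `WebChromeClient.onCreateWindow` on Android (when multiple windows are enabled) and `webView(_:createWebViewWith:for:windowFeatures:)` on `WKUIDelegate` for iOS. Schemes such as `mailto:` or `tel:` would need their own branch if policy allows them.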

## 5. Knowledge-Base Sync Pipeline

- Use web sync for crawlable documentation.
- Use a custom API connector for pull or push synchronization with an external CMS.
- Re-run the sync on the same cadence as content releases.
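
For the custom connector path, each run can be reduced to a diff between the CMS and what was last synced. This minimal sketch assumes every article has a stable `id` and a `revision` string (a version or content hash); the types and `planSync` are hypothetical, and the fetch and push calls are left out.

```typescript
// Assumed article metadata, available from both the CMS and the last sync.
interface ArticleRef {
  id: string;
  revision: string;
}

// Article ids grouped by the action the connector should take.
interface SyncPlan {
  create: string[];
  update: string[];
  remove: string[];
}

function planSync(cms: ArticleRef[], synced: ArticleRef[]): SyncPlan {
  // An empty listing may be a failed export; refuse to delete everything.
  if (cms.length === 0 && synced.length > 0) {
    throw new Error("CMS returned no articles; aborting sync");
  }

  const syncedRevision = new Map<string, string>(
    synced.map((a): [string, string] => [a.id, a.revision]),
  );
  const cmsIds = new Set(cms.map((a) => a.id));

  return {
    // In the CMS but never synced.
    create: cms.filter((a) => !syncedRevision.has(a.id)).map((a) => a.id),
    // In both, with a different revision.
    update: cms
      .filter(
        (a) => syncedRevision.has(a.id) && syncedRevision.get(a.id) !== a.revision,
      )
      .map((a) => a.id),
    // Synced earlier but no longer in the CMS.
    remove: synced.filter((a) => !cmsIds.has(a.id)).map((a) => a.id),
  };
}
```

Unchanged articles produce no actions, so repeating a run after a successful sync is a no-op.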
