# Common Drift and Breaks

## SDK Not Ready

Symptoms:
- `window.zoomCampaignSdk` is undefined when page code tries to use it.

Fix:
- Register SDK-dependent logic only after the `zoomCampaignSdk:ready` event fires.
- Prefer `waitForReady()` when the loaded SDK exposes it.
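
A minimal sketch of this readiness gate follows. It assumes that `zoomCampaignSdk:ready` is dispatched on `window` and that `waitForReady()` is a method of `window.zoomCampaignSdk` returning a Promise; confirm both against your SDK version. The helper name `onCampaignSdkReady` is hypothetical.

```javascript
// Hypothetical helper: calls `callback` with the SDK object once it is ready.
function onCampaignSdkReady(win, callback) {
  const sdk = win.zoomCampaignSdk;

  // Assumption: waitForReady() lives on the SDK object and returns a Promise.
  if (sdk && typeof sdk.waitForReady === 'function') {
    Promise.resolve(sdk.waitForReady())
      .then(() => callback(win.zoomCampaignSdk))
      .catch((err) => console.error('SDK readiness handling failed:', err));
    return;
  }

  // Assumption: the ready event is dispatched on window.
  // The SDK is read inside the handler because it may not exist yet.
  win.addEventListener(
    'zoomCampaignSdk:ready',
    () => callback(win.zoomCampaignSdk),
    { once: true }
  );
}
```

Call it as `onCampaignSdkReady(window, (sdk) => { /* register logic */ })`. When relying on the event path, call it before the SDK script runs, since a listener added after the event has fired is never invoked.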

## Campaign Configured but Not Showing

Checks:
- Confirm that campaign targeting includes mobile when using an Android/iOS WebView.
- Confirm that the style/config API requests return successful responses.
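
One way to spot failed style/config calls from the page is the browser's Resource Timing API, sketched here. `summarizeSdkRequests` is a hypothetical helper.

```javascript
// Hypothetical helper: classifies resource timing entries by response status.
function summarizeSdkRequests(entries) {
  return entries
    .map((entry) => {
      // A missing or hidden responseStatus is normalized to 0.
      const status = entry.responseStatus || 0;
      let verdict = 'unknown';
      if (status >= 400) verdict = 'failed';
      else if (status >= 200) verdict = 'ok';
      return { url: entry.name, status, verdict };
    });
}
```

Run `console.table(summarizeSdkRequests(performance.getEntriesByType('resource')))` in the page console. Not every browser engine exposes `responseStatus`, and it reads as 0 for cross-origin requests made without CORS, so check `unknown` rows in the network inspector.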

## Subdomain/Login Failures

Symptoms:
- Login fails due to a subdomain connection issue.

Fix:
- Verify the subdomain allowlist and environment settings in Virtual Agent preferences.

## Script Tag Loads Inconsistently

Cause:
- `defer` delays the script until HTML parsing finishes, which can break the expected execution order in certain third-party-link flows.

Fix:
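- Remove `defer` or use `async`, depending on the page lifecycle. A plain script tag blocks parsing and runs in document order, while an `async` script runs as soon as it downloads, with no ordering guarantee.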
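
If you choose `async`, one option is to inject the script from code and make ordering explicit through its `load` event, as in this sketch. The helper `loadScriptAsync` and its parameters are hypothetical; take the real script URL and any required attributes from your own embed snippet.

```javascript
// Hypothetical helper: injects an async script and reports load or failure.
// Assumption: `src` and `attrs` are copied from your embed snippet.
function loadScriptAsync(doc, src, attrs, onLoad, onError) {
  const script = doc.createElement('script');
  script.src = src;
  script.async = true; // Default for injected scripts; set here for clarity.
  for (const [name, value] of Object.entries(attrs)) {
    script.setAttribute(name, value);
  }
  // Listeners are attached before insertion so neither event is missed.
  script.addEventListener('load', onLoad, { once: true });
  script.addEventListener('error', onError, { once: true });
  doc.head.appendChild(script);
  return script;
}
```

The `load` event only means the script has executed, so SDK calls should still wait for `zoomCampaignSdk:ready` or `waitForReady()`.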

## Deprecated URL Command Usage

Symptoms:
- The legacy `openURL` command path behaves unpredictably across versions.

Fix:
- Use DOM links (`target="_blank"`) or `window.open`, paired with explicit native navigation handlers.
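
The web side of both options can be sketched with standard DOM calls. The helper names are hypothetical, and the http/https-only check and `noopener` setting are added precautions rather than stated SDK requirements.

```javascript
// Hypothetical helper: parses the URL and rejects schemes such as javascript:.
// Assumption: only http and https links should be opened.
function toWebUrl(url) {
  const parsed = new URL(url);
  if (parsed.protocol !== 'https:' && parsed.protocol !== 'http:') {
    throw new Error(`Unsupported URL scheme: ${parsed.protocol}`);
  }
  return parsed.href;
}

// Hypothetical helper, option 1: build a DOM link that opens in a new context.
function createExternalLink(doc, url, label) {
  const link = doc.createElement('a');
  link.href = toWebUrl(url);
  link.target = '_blank';
  link.rel = 'noopener'; // The new page gets no window.opener reference.
  link.textContent = label;
  return link;
}

// Hypothetical helper, option 2: call from a click handler to avoid popup blocking.
function openExternal(win, url) {
  win.open(toWebUrl(url), '_blank', 'noopener');
}
```

Inside a WebView the host app still decides what a new-window request does. On Android that is typically `WebChromeClient.onCreateWindow` (with `setSupportMultipleWindows(true)`), and on iOS the `WKUIDelegate` method `webView(_:createWebViewWith:for:windowFeatures:)`.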
