---
name: virtual-agent/web
description: "Zoom Virtual Agent SDK for web embeds. Use for campaign or entry ID chat launch, event-driven controls, user context updates, and CSP-safe deployment."
user-invocable: false
triggers:
  - "virtual agent web"
  - "zoomCampaignSdk"
  - "zcc-sdk"
  - "campaign embed"
  - "entry id"
  - "waitForReady"
  - "engagement_started"
---

# Zoom Virtual Agent SDK - Web

Official docs:
- https://developers.zoom.us/docs/virtual-agent/web/
- https://developers.zoom.us/docs/virtual-agent/web/reference/

## Quick Links

1. [concepts/lifecycle-and-events.md](concepts/lifecycle-and-events.md)
2. [examples/campaign-and-entry-patterns.md](examples/campaign-and-entry-patterns.md)
3. [references/web-reference-map.md](references/web-reference-map.md)
4. [troubleshooting/common-issues.md](troubleshooting/common-issues.md)

## Hard Guardrails

- Gate SDK calls behind readiness: wait for the `zoomCampaignSdk:ready` event or `waitForReady()`.
- Do not call `show`, `hide`, `open`, or `close` before the SDK finishes initializing.
- Validate the Content Security Policy (CSP) and script host policy before debugging business logic.
- Prefer the campaign embed over an entry ID launch when minimizing user friction is a priority.
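
The readiness guardrails can be sketched as a small gate that queues control calls until `zoomCampaignSdk:ready` fires, then replays them in order. This is a minimal sketch, not SDK code: `createReadyGate`, `CampaignSdk`, and the stub objects are hypothetical names, and the zero-argument method signatures and DOM-style event dispatch are assumptions to check against the official reference.

```typescript
// Assumption: these four methods take no arguments; confirm in the SDK reference.
interface CampaignSdk {
  show(): void;
  hide(): void;
  open(): void;
  close(): void;
}
type SdkAction = keyof CampaignSdk;

// Hypothetical helper (not part of the SDK): defers calls until the ready event.
function createReadyGate(
  target: EventTarget,
  getSdk: () => CampaignSdk | undefined,
): (action: SdkAction) => void {
  let ready = false;
  const pending: SdkAction[] = [];

  // Look the SDK up at call time, since it may not exist when the gate is created.
  const run = (action: SdkAction): void => {
    const sdk = getSdk();
    if (!sdk) throw new Error(`SDK unavailable for ${action}()`);
    sdk[action]();
  };

  // Assumption: readiness is dispatched as a DOM-style event on `target`.
  target.addEventListener(
    "zoomCampaignSdk:ready",
    () => {
      ready = true;
      // Empty the queue and replay the deferred calls in their original order.
      pending.splice(0).forEach((action) => run(action));
    },
    { once: true },
  );

  return (action: SdkAction): void => {
    if (ready) run(action);
    else pending.push(action);
  };
}

// Demo with hypothetical stubs standing in for the page and the SDK object.
const calls: string[] = [];
const stubSdk: CampaignSdk = {
  show: () => { calls.push("show"); },
  hide: () => { calls.push("hide"); },
  open: () => { calls.push("open"); },
  close: () => { calls.push("close"); },
};
const bus = new EventTarget();
const callSdk = createReadyGate(bus, () => stubSdk);

callSdk("show"); // queued: the ready event has not fired yet
callSdk("open"); // queued
const callsBeforeReady = calls.length; // 0
bus.dispatchEvent(new Event("zoomCampaignSdk:ready")); // replays show, then open
callSdk("close"); // runs immediately
```

In a browser, the target would likely be `window` and the getter would return the `zoomCampaignSdk` object (both assumptions). Create the gate before the SDK script loads; a listener registered after the event fires never sees it, and queued calls would stay pending.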

## Chaining

- Product-level architecture and drift checks: [../SKILL.md](../SKILL.md)
- Contact Center web context: [../../contact-center/web/SKILL.md](../../contact-center/web/SKILL.md)
- OAuth or REST for backend workflows: [../../oauth/SKILL.md](../../oauth/SKILL.md), [../../rest-api/SKILL.md](../../rest-api/SKILL.md)
