# Lifecycle and Events (Web)

## Lifecycle

1. Inject the SDK script with your API key and environment.
2. Wait for the `zoomCampaignSdk:ready` event or for `waitForReady()` to complete.
3. Register event listeners.
4. Execute control calls (`open`, `close`, `show`, `hide`, `endChat`).
5. Optionally refresh user variables via `updateUserContext()`.
6. Remove listeners during page teardown.
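
The steps above can be sketched as a single mount function that returns its own teardown. In this minimal sketch, the ready event fires on `window` and the SDK is exposed as `window.zoomCampaignSdk`. `mountAgent`, `loadScript`, `registerListeners`, and the interfaces are hypothetical names.

```typescript
type Handler = () => void;

// Subset of the SDK methods used in this sketch.
interface LifecycleSdk {
  show(): void;
  updateUserContext(): void;
}

// View of `window` with the `zoomCampaignSdk` global.
interface ReadyHost {
  zoomCampaignSdk?: LifecycleSdk;
  addEventListener(type: string, listener: Handler): void;
  removeEventListener(type: string, listener: Handler): void;
}

// Hypothetical helper: runs steps 1-5 and returns the step 6 teardown.
function mountAgent(
  host: ReadyHost,
  loadScript: () => void, // hypothetical: injects the script (API key, environment)
  registerListeners: (sdk: LifecycleSdk) => () => void, // hypothetical: adds event listeners, returns a remover
): () => void {
  let removeListeners: (() => void) | undefined;

  const onReady: Handler = () => {
    const sdk = host.zoomCampaignSdk;
    if (!sdk) return;
    removeListeners = registerListeners(sdk); // step 3: register listeners
    sdk.show(); // step 4: control call
    sdk.updateUserContext(); // step 5: optional refresh
  };

  // Step 2 is armed before step 1 so an early ready event is not missed.
  host.addEventListener("zoomCampaignSdk:ready", onReady);
  loadScript();

  // Step 6: remove listeners.
  return () => {
    host.removeEventListener("zoomCampaignSdk:ready", onReady);
    if (removeListeners) removeListeners();
  };
}
```

In a page, pass `window` as `host` and call the returned function on `pagehide` or when the owning component unmounts.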

## Event Surface

- `open`
- `close`
- `show`
- `hide`
- `engagement_started`
- `engagement_ended`
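
The six events form three on/off pairs, so one way to consume them is to fold them into a small state object. The `engagement_*` events mark the conversation lifecycle. `AgentEvent`, `AgentState`, and `reduceAgentState` are hypothetical names.

```typescript
// Event names are taken from the Event Surface list.
type AgentEvent =
  | "open"
  | "close"
  | "show"
  | "hide"
  | "engagement_started"
  | "engagement_ended";

// Hypothetical app-side state: one flag per event pair.
interface AgentState {
  isOpen: boolean;
  isVisible: boolean;
  isEngaged: boolean;
}

// Hypothetical reducer: each event sets exactly one flag on a new object.
function reduceAgentState(state: AgentState, event: AgentEvent): AgentState {
  switch (event) {
    case "open":
      return { ...state, isOpen: true };
    case "close":
      return { ...state, isOpen: false };
    case "show":
      return { ...state, isVisible: true };
    case "hide":
      return { ...state, isVisible: false };
    case "engagement_started":
      return { ...state, isEngaged: true };
    case "engagement_ended":
      return { ...state, isEngaged: false };
  }
}

// Replay a sample sequence from an all-false starting state.
const initialState: AgentState = { isOpen: false, isVisible: false, isEngaged: false };
const sampleEvents: AgentEvent[] = ["show", "open", "engagement_started", "close"];
const finalState = sampleEvents.reduce(reduceAgentState, initialState);
// finalState: { isOpen: false, isVisible: true, isEngaged: true }
```

Keeping the flags independent avoids inferring one state from another, such as treating `close` as the end of an engagement.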

## Method Surface

- `open()`
- `close()`
- `endChat()`
- `hide()`
- `show()`
- `ChangeCampaign(id, channel?)`
- `updateUserContext()`
- `waitForInit()`
- `waitForReady()`
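
Control methods belong after the readiness step, so callers can gate them behind `waitForReady()`. This is a minimal sketch, assuming `waitForReady()` returns a promise and that `id` and `channel` are strings. `ControlSdk` and `switchCampaign` are hypothetical names.

```typescript
// Method names come from the Method Surface list; the types are assumptions.
interface ControlSdk {
  waitForReady(): Promise<void>;
  ChangeCampaign(id: string, channel?: string): void;
  updateUserContext(): void;
  show(): void;
}

// Hypothetical helper: switch campaigns only once the SDK reports ready.
async function switchCampaign(
  sdk: ControlSdk,
  id: string,
  channel?: string,
): Promise<void> {
  await sdk.waitForReady();

  // Omit the optional argument entirely instead of passing `undefined`.
  if (channel === undefined) {
    sdk.ChangeCampaign(id);
  } else {
    sdk.ChangeCampaign(id, channel);
  }

  sdk.updateUserContext(); // optional refresh of user variables
  sdk.show();
}
```

`ChangeCampaign` is listed with a capital `C`, unlike the other methods, so the sketch keeps that casing.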
