# Campaign and Entry Patterns

## Campaign-First Pattern (Recommended)

```html
<script data-apikey="YOUR_API_KEY" src="https://us01ccistatic.zoom.us/us01cci/web-sdk/zcc-sdk.js"></script>
<script>
window.addEventListener('zoomCampaignSdk:ready', () => {
  window.zoomCampaignSdk.show();
  window.zoomCampaignSdk.on('engagement_started', () => {
    console.log('engagement started');
  });
});
</script>
```
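
A listener added after `zoomCampaignSdk:ready` has fired will not see that event, which matters for lazily loaded code. One possible workaround, sketched here, is to capture the event once in a promise and share it. The helper name `createSdkReady`, its `win` parameter, and the 10-second timeout are assumptions for illustration, not part of the SDK.

```javascript
// Hypothetical helper (not an SDK API): turns the ready event into a promise.
// `win` is the page's window object; the default timeout is an assumed value.
function createSdkReady(win, timeoutMs = 10000) {
  return new Promise((resolve, reject) => {
    const onReady = () => {
      clearTimeout(timer);
      resolve(win.zoomCampaignSdk);
    };

    // Reject if the event never arrives, e.g. when the script fails to load.
    const timer = setTimeout(() => {
      win.removeEventListener('zoomCampaignSdk:ready', onReady);
      reject(new Error(`zoomCampaignSdk not ready after ${timeoutMs} ms`));
    }, timeoutMs);

    // { once: true } removes the listener after the first ready event.
    win.addEventListener('zoomCampaignSdk:ready', onReady, { once: true });
  });
}
```

Create the promise early, for example `const sdkReady = createSdkReady(window);` in a script placed before the SDK tag. Later code can then call `sdkReady.then((sdk) => sdk.show())` whether or not the event has already fired.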

## Runtime User Context Refresh

```javascript
window.zoomCampaignSdkConfig = {
  env: 'us01',
  apikey: 'YOUR_API_KEY',
  firstName: 'Ada',
  email: 'ada@example.com'
};

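window.addEventListener('zoomCampaignSdk:ready', async () => {
  // Feature-detect waitForReady() and await it only when it is available.
  if (window.zoomCampaignSdk.waitForReady) {
    await window.zoomCampaignSdk.waitForReady();
  }
  // Refresh the user context once the SDK is fully ready.
  window.zoomCampaignSdk.updateUserContext();
});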
```

## Entry ID Fallback Pattern

Use an entry ID only when your flow must collect pre-chat data that campaign configuration cannot handle; otherwise, use the campaign-first pattern.
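
That rule can be sketched as a small selection function. It assumes your app keeps its own lists of the pre-chat fields a flow requires and the fields campaign configuration covers. `chooseLaunchMode`, its return values, and the field names are hypothetical and do not call the SDK.

```javascript
// Hypothetical helper (not an SDK API): campaign by default, entry ID as fallback.
// Both arguments are assumed to be arrays of field names maintained by the app.
function chooseLaunchMode(requiredFields, campaignFields) {
  const covered = new Set(campaignFields);

  // Pre-chat fields that campaign configuration does not cover.
  const uncovered = requiredFields.filter((field) => !covered.has(field));

  return {
    mode: uncovered.length === 0 ? 'campaign' : 'entryId',
    uncovered
  };
}

// 'orderNumber' is a hypothetical field that the campaign does not cover.
const launch = chooseLaunchMode(['email', 'orderNumber'], ['firstName', 'email']);
console.log(launch.mode); // prints "entryId"
```

Returning the uncovered fields alongside the mode records why the fallback was chosen, which makes it easier to move back to a campaign once those fields are covered.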
