# Web Reference Map

## Core Docs

- Get started: https://developers.zoom.us/docs/virtual-agent/web/get-started/
- Chat embed: https://developers.zoom.us/docs/virtual-agent/web/chat/
- Campaign controls: https://developers.zoom.us/docs/virtual-agent/web/campaigns/
- SDK reference: https://developers.zoom.us/docs/virtual-agent/web/reference/

## Operational Notes

- Campaign mode lets admins manage routing centrally, which reduces how often app code has to change.
- Entry ID mode can add friction, so use it selectively.
- Include the script host, the Content Security Policy (CSP), and environment alignment (`us01`/`eu01`) in preflight checks.
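
The preflight note above can be sketched as a small script. This is a minimal sketch, assuming the SDK script is served over HTTPS; confirm this against the core docs. The function names and the `example.com` host are hypothetical, and the CSP matching is simplified (no ports, paths, nonces, hashes, or `'strict-dynamic'`).

```python
from typing import Dict, List, Optional
from urllib.parse import urlsplit

ENVIRONMENTS = ("us01", "eu01")


def script_sources(csp: str) -> Optional[List[str]]:
    """Return the source list governing <script> elements, or None if there is none."""
    directives: Dict[str, List[str]] = {}
    for part in csp.split(";"):
        tokens = part.split()
        if tokens:
            # When a directive is repeated, only the first occurrence counts.
            directives.setdefault(tokens[0].lower(), tokens[1:])
    # CSP fallback order for script elements.
    for name in ("script-src-elem", "script-src", "default-src"):
        if name in directives:
            return directives[name]
    return None


def source_allows(source: str, host: str) -> bool:
    """Simplified match of one CSP source against an HTTPS host."""
    source = source.lower()
    if source in ("*", "https:"):
        return True
    if source.startswith("https://"):
        source = source[len("https://"):]
    source = source.rstrip("/")
    if source.startswith("*."):
        # "*.example.com" matches subdomains but not "example.com" itself.
        return host.endswith(source[1:])
    return source == host


def preflight(script_url: str, csp: str, environment: str) -> List[str]:
    """Hypothetical helper: return a list of problems (empty if none were found)."""
    problems: List[str] = []
    url = urlsplit(script_url)
    host = url.hostname or ""

    # Assumption: the SDK script is served over HTTPS.
    if url.scheme != "https" or not host:
        problems.append("script URL must be an absolute https URL")

    if environment not in ENVIRONMENTS:
        problems.append(f"unknown environment {environment}")

    sources = script_sources(csp)
    if sources is not None and not any(source_allows(s, host) for s in sources):
        problems.append(f"CSP does not allow scripts from {host}")
    return problems


if __name__ == "__main__":
    # Hypothetical host and policy; substitute the values from your deployment.
    print(preflight(
        "https://sdk.example.com/sdk.js",
        "default-src 'self'; script-src 'self' https://*.example.com",
        "eu01",
    ))
    # []
```

Returning every problem instead of stopping at the first one lets a single run report all mismatches. The sketch inspects only script-loading directives, so review the rest of the policy separately.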
