# Common Web Issues

## `window.zoomCampaignSdk` Is Undefined

- Confirm the SDK script URL is reachable and not blocked (check the request status in the browser's network panel).
- Confirm initialization has completed before calling any SDK methods.
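
One way to avoid calling methods too early is to wait for the global to appear and fail with a clear error if it never does. This is a minimal polling sketch: `waitForSdk`, its options, and the default timings are hypothetical.

```javascript
// Hypothetical helper (not part of the Zoom SDK).
// `host` is the object that receives the global: pass `window` in a browser.
function waitForSdk(host, { timeoutMs = 10000, intervalMs = 100 } = {}) {
  return new Promise((resolve, reject) => {
    const deadline = Date.now() + timeoutMs;
    const check = () => {
      if (host.zoomCampaignSdk) {
        resolve(host.zoomCampaignSdk);
      } else if (Date.now() >= deadline) {
        reject(new Error("zoomCampaignSdk not defined: check the script URL"));
      } else {
        setTimeout(check, intervalMs); // Not there yet: try again shortly.
      }
    };
    check();
  });
}
```

Call it as `waitForSdk(window).then(...)`. Still confirm that initialization completed before method calls.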

## CSP Blocks SDK

- Allow the sources the Zoom SDK requires in the `script-src`, `connect-src`, `media-src`, `font-src`, and `img-src` CSP directives.
- Re-test with the browser console open and look for WebAssembly or WebSocket policy violations.
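
The sketch below shows the shape of a policy covering those five resource types. The host `sdk.example.com` is a placeholder and `buildCsp` is a hypothetical helper; take the real origins from Zoom's documentation or from the blocked URLs in the console. Whether your SDK version needs the WebAssembly and WebSocket entries is an assumption to verify.

```javascript
// Placeholder host: replace with the origins the SDK actually requires.
const SDK_HOST = "sdk.example.com";

const directives = {
  // Assumption: the SDK compiles WebAssembly, which 'wasm-unsafe-eval' permits.
  "script-src": ["'self'", `https://${SDK_HOST}`, "'wasm-unsafe-eval'"],
  // Assumption: the SDK opens WebSockets, which are governed by connect-src.
  "connect-src": ["'self'", `https://${SDK_HOST}`, `wss://${SDK_HOST}`],
  "media-src": ["'self'", `https://${SDK_HOST}`],
  "font-src": ["'self'", `https://${SDK_HOST}`],
  "img-src": ["'self'", `https://${SDK_HOST}`],
};

// Hypothetical helper: sources are space-separated, directives semicolon-separated.
function buildCsp(policy) {
  return Object.entries(policy)
    .map(([name, sources]) => `${name} ${sources.join(" ")}`)
    .join("; ");
}

console.log(`Content-Security-Policy: ${buildCsp(directives)}`);
```

Merge these sources into your existing policy rather than replacing it. Sending the value as `Content-Security-Policy-Report-Only` first surfaces violations without blocking anything.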

## Campaign Not Triggering

- Verify that the current page satisfies the campaign's targeting rules and page conditions.
- Inspect the SDK's network calls and confirm the config and style requests return the expected responses.
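
For a quick first pass from the console, you can filter the browser's Resource Timing entries. This is a rough sketch: `summarizeRequests` is hypothetical, and you pass it a pattern that matches the URLs the network panel shows.

```javascript
// Hypothetical helper: summarizes resource timing entries whose URL matches.
function summarizeRequests(entries, pattern) {
  return entries
    .filter((entry) => pattern.test(entry.name))
    .map((entry) => ({
      url: entry.name,
      // responseStatus can be 0 or missing (for example, on some cross-origin
      // requests or in browsers that do not support it).
      status: entry.responseStatus || "unknown",
      durationMs: Math.round(entry.duration),
    }));
}
```

Run `console.table(summarizeRequests(performance.getEntriesByType("resource"), /YOUR_URL_PATTERN/i))` on the affected page. Timing entries do not include response bodies, so open matching requests in the network panel to read their contents.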

## Third-Party Link Behavior

- Avoid relying on `defer` script timing when startup code opens external links; deferred scripts run only after the document has been parsed.
- Handle `target="_blank"` links and `window.open` calls explicitly instead of relying on default behavior.
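
A minimal sketch of explicit handling routes both flows through one function. `openExternal` and `installLinkHandler` are hypothetical names, and the example assumes the links live in the host document; clicks inside an iframe do not bubble up to it.

```javascript
// Hypothetical helper: opens http(s) URLs in a new tab. Pass `window` as `win`.
function openExternal(win, rawUrl) {
  const url = new URL(rawUrl, win.location.href); // Resolves relative URLs.
  if (url.protocol !== "https:" && url.protocol !== "http:") return false;
  // noopener stops the new page from reaching back through window.opener.
  win.open(url.href, "_blank", "noopener,noreferrer");
  return true;
}

// Hypothetical helper: one delegated listener also covers links added later.
// Assumption: the links are rendered in the host document, not in an iframe.
function installLinkHandler(win) {
  win.document.addEventListener("click", (event) => {
    const link = event.target.closest?.('a[href][target="_blank"]');
    // Other schemes (such as mailto:) fall through to the browser default.
    if (link && openExternal(win, link.href)) event.preventDefault();
  });
}
```

Call `installLinkHandler(window)` once, and use `openExternal(window, url)` in place of direct `window.open` calls. Trigger it from a user gesture such as a click, since popup blockers typically reject windows opened during page load.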
