# Webhooks 5-Minute Preflight Runbook

Use this before deep debugging. It catches common webhook failures quickly.

## Skill Doc Standard Note

- The standard agent-skill entrypoint is `SKILL.md`.
- This runbook is a recommended operational convention, not a required skill file.
- `SKILL.md` also serves as the navigation convention for larger skill docs.

## 1) Confirm Endpoint Reachability

- Public HTTPS endpoint is reachable from Zoom.
- Reverse proxy routes to the correct service path.

## 2) Confirm Signature Verification

- Verify `x-zm-signature` against the raw request body.
- Include `x-zm-request-timestamp` in the signed payload, and reject stale timestamps to limit replay.
- Do not re-serialize parsed JSON to build the signed payload.
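
A minimal sketch of the stale-timestamp check, assuming the header carries Unix time in seconds. The `is_fresh` helper and the 5-minute tolerance are hypothetical choices, not values mandated by Zoom.

```python
import time
from typing import Optional

# Assumption: 5-minute tolerance; tune it for your clock skew.
MAX_SKEW_SECONDS = 300


def is_fresh(timestamp_header: Optional[str], now: Optional[float] = None) -> bool:
    """Hypothetical helper: True if the timestamp is inside the tolerance window."""
    try:
        # Assumption: x-zm-request-timestamp is Unix time in seconds.
        sent_at = int(timestamp_header)
    except (TypeError, ValueError):
        return False  # Missing or malformed header: reject.
    current = time.time() if now is None else now
    # abs() also rejects timestamps too far in the future.
    return abs(current - sent_at) <= MAX_SKEW_SECONDS
```

If valid events are rejected as stale, check the server clock before widening the window.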

### Signature Formula Reminder

```text
payload = "v0:" + x-zm-request-timestamp + ":" + raw_body
expected = "v0=" + hex(HMAC_SHA256(webhook_secret, payload))
```

If `raw_body` differs from the original bytes (for example, after pretty-printing or re-stringifying), verification fails.
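
The formula above can be sketched as follows, assuming a hex-encoded digest and access to the unparsed request bytes. The `sign` and `verify_signature` helpers, the secret, the timestamp, and the sample body are hypothetical.

```python
import hashlib
import hmac
import json


def sign(secret: str, timestamp: str, raw_body: bytes) -> str:
    """Hypothetical helper: build the expected x-zm-signature value."""
    payload = b"v0:" + timestamp.encode() + b":" + raw_body
    # Assumption: the digest is sent as lowercase hex.
    digest = hmac.new(secret.encode(), payload, hashlib.sha256).hexdigest()
    return "v0=" + digest


def verify_signature(secret: str, timestamp: str, raw_body: bytes, header: str) -> bool:
    """Hypothetical helper: compare signatures in constant time."""
    expected = sign(secret, timestamp, raw_body)
    return hmac.compare_digest(expected.encode(), header.encode())


# Hypothetical sample values.
secret, timestamp = "test-secret", "1700000000"
raw = b'{"event":"meeting.started"}'
header = sign(secret, timestamp, raw)

# json.dumps adds a space after ":", so the bytes no longer match.
reserialized = json.dumps(json.loads(raw)).encode()

print(verify_signature(secret, timestamp, raw, header))           # True
print(verify_signature(secret, timestamp, reserialized, header))  # False
```

Both bodies parse to the same JSON, yet only the original bytes verify. Capture the body before any JSON middleware touches it.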

## 3) Confirm URL Validation Handling

- Detect the `endpoint.url_validation` challenge and answer it directly instead of passing it to business logic.
- Return the received `plainToken` and the computed `encryptedToken` in the response body.

### URL Validation Reminder

On `event = endpoint.url_validation`, compute the HMAC-SHA256 of `payload.plainToken` with your webhook secret as the key. Return the unmodified `plainToken` and the hex digest as `encryptedToken`.
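
A minimal sketch of the challenge response, assuming HMAC-SHA256 with a hex-encoded digest. The `url_validation_response` helper is hypothetical and takes the already parsed request body.

```python
import hashlib
import hmac
from typing import Optional


def url_validation_response(event: dict, secret: str) -> Optional[dict]:
    """Hypothetical helper: JSON body for the challenge, or None for other events."""
    if event.get("event") != "endpoint.url_validation":
        return None
    plain_token = event["payload"]["plainToken"]
    # Assumption: encryptedToken is the hex HMAC-SHA256 of plainToken.
    encrypted_token = hmac.new(
        secret.encode(), plain_token.encode(), hashlib.sha256
    ).hexdigest()
    return {"plainToken": plain_token, "encryptedToken": encrypted_token}
```

Run this only after the signature check from step 2. Otherwise anyone can submit an arbitrary `plainToken` and have the endpoint sign it with your secret.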

## 4) Confirm Event Subscription Setup

- Event subscriptions are enabled in the app's feature config.
- Required event types are selected and saved.

## 5) Confirm Processing Pattern

- Respond HTTP 200 quickly.
- Process business logic asynchronously.
- Make handlers idempotent for retries.
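
One way to sketch the acknowledge-then-process pattern, using an in-process queue and a worker thread as a stand-in for a real job system. All names (`handle_webhook`, `process_event`, `worker`) and the sample event are hypothetical, and the event is assumed to be verified already.

```python
import logging
import queue
import threading

jobs: "queue.Queue[dict]" = queue.Queue()
processed = []


def process_event(event: dict) -> None:
    """Hypothetical business logic; here it only records the event name."""
    processed.append(event["event"])


def worker() -> None:
    """Drain the queue off the request path."""
    while True:
        event = jobs.get()
        try:
            process_event(event)
        except Exception:
            # Log and continue so one bad event does not stop the worker.
            logging.exception("webhook processing failed")
        finally:
            jobs.task_done()


def handle_webhook(event: dict) -> int:
    """Hypothetical handler. Assumption: the signature was already verified."""
    jobs.put(event)
    return 200  # Acknowledge without waiting for process_event.


threading.Thread(target=worker, daemon=True).start()

status = handle_webhook({"event": "meeting.started"})
jobs.join()  # Demo only: wait until the worker has finished.
print(status, processed)  # 200 ['meeting.started']
```

An in-memory queue loses acknowledged events if the process crashes, so a durable queue is the safer choice in production.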

## 6) Quick Probes

- A locally signed test payload passes signature verification.
- A Zoom test event reaches the endpoint and is logged.
- Logs show no repeated non-200 responses.
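
For the local probe, a sketch that signs a test payload with the step 2 formula and posts it. It assumes a hex digest and a timestamp in seconds; `build_signed_request` and `send_probe` are hypothetical helpers.

```python
import hashlib
import hmac
import json
import time
import urllib.error
import urllib.request


def build_signed_request(url: str, secret: str, event: dict) -> urllib.request.Request:
    """Hypothetical helper: POST request signed over the exact bytes it sends."""
    raw_body = json.dumps(event).encode()
    timestamp = str(int(time.time()))  # Assumption: Unix time in seconds.
    payload = b"v0:" + timestamp.encode() + b":" + raw_body
    digest = hmac.new(secret.encode(), payload, hashlib.sha256).hexdigest()
    headers = {
        "Content-Type": "application/json",
        "x-zm-request-timestamp": timestamp,
        "x-zm-signature": "v0=" + digest,
    }
    return urllib.request.Request(url, data=raw_body, headers=headers, method="POST")


def send_probe(url: str, secret: str, event: dict) -> int:
    """Hypothetical helper: send the probe and return the HTTP status code."""
    request = build_signed_request(url, secret, event)
    try:
        with urllib.request.urlopen(request, timeout=5) as response:
            return response.status
    except urllib.error.HTTPError as err:
        return err.code  # 4xx/5xx responses are raised as HTTPError.
```

Call `send_probe` twice, once with the real secret and once with a wrong one. The first should be accepted and the second rejected.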

### Copy/Paste Validation Commands

```bash
# 1) Reachability check (replace with your webhook route)
# This sends a GET; a POST-only route may answer 404/405 and still be reachable
curl -sS -i "https://your-domain.example/webhook"

# 2) Check service logs quickly while sending test events
# (replace command with your runtime: pm2/docker/systemd)
pm2 logs your-service --lines 100

# 3) Basic endpoint health check if available
curl -sS -i "https://your-domain.example/health"
```

Expected: the endpoint is reachable over HTTPS, each event is processed once, and webhook deliveries consistently receive 2xx responses.

## 7) Fast Decision Tree

- **No events received** -> endpoint unreachable or wrong subscription.
- **401 invalid signature** -> raw body mismatch or secret mismatch.
- **Duplicate events** -> missing idempotency, or delayed responses triggering retries.
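
To split the 401 branch, a diagnostic sketch that assumes you captured both the bytes received on the wire and the bytes your verifier actually hashed. The `diagnose_401` helper and its messages are hypothetical, and a hex digest is assumed.

```python
import hashlib
import hmac


def diagnose_401(secret: str, timestamp: str, wire_body: bytes,
                 hashed_body: bytes, header: str) -> str:
    """Hypothetical helper: narrow down why a signature check failed."""

    def matches(body: bytes) -> bool:
        payload = b"v0:" + timestamp.encode() + b":" + body
        # Assumption: the digest is sent as lowercase hex.
        digest = hmac.new(secret.encode(), payload, hashlib.sha256).hexdigest()
        return hmac.compare_digest(("v0=" + digest).encode(), header.encode())

    if matches(hashed_body):
        return "signature ok"  # Look elsewhere, e.g. the timestamp check.
    if matches(wire_body):
        return "raw body mismatch"  # Secret is right; the app altered the body.
    # Neither body verifies: wrong secret, or a proxy changed the request.
    return "secret mismatch or request altered upstream"
```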

## 8) Retry and Idempotency Guardrail

- Treat webhook delivery as at-least-once.
- Deduplicate on a stable key (event ID, timestamp, or resource key) before applying side effects.
- Keep handlers safe to re-run.
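
A minimal deduplication sketch using a SQLite primary key as the guard. The table, helpers, and sample event are hypothetical, and it assumes `event`, `event_ts`, and `payload.object.id` are present and stay the same across retries; check this for your event types.

```python
import sqlite3
from typing import Callable

# Hypothetical store; use a persistent, shared database in production.
conn = sqlite3.connect(":memory:")
conn.execute("CREATE TABLE seen (dedup_key TEXT PRIMARY KEY)")


def dedup_key(event: dict) -> str:
    """Assumption: these fields exist and are stable across retries."""
    resource_id = event["payload"]["object"]["id"]
    return f"{event['event']}:{event['event_ts']}:{resource_id}"


def handle_once(event: dict, side_effect: Callable[[dict], None]) -> bool:
    """Run side_effect for unseen events; return False for duplicates."""
    with conn:  # Commits on success, rolls back if side_effect raises.
        cur = conn.execute(
            "INSERT OR IGNORE INTO seen (dedup_key) VALUES (?)",
            (dedup_key(event),),
        )
        if cur.rowcount == 0:
            return False  # Key already recorded: skip the side effect.
        side_effect(event)
    return True


# Hypothetical sample event, delivered twice.
sample = {"event": "meeting.started", "event_ts": 1700000000000,
          "payload": {"object": {"id": "123"}}}
calls = []
print(handle_once(sample, calls.append))  # True
print(handle_once(sample, calls.append))  # False
```

Rolling back the key on failure lets a later attempt run the event again. A crash after the side effect but before the commit also causes a re-run, which is why the handler itself must stay safe to repeat.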
