---
name: setup-zoom-webhooks
description: Reference skill for Zoom webhooks. Use after routing to an event-driven workflow when implementing subscriptions, signature verification, delivery handling, retries, or event-type selection.
triggers:
  - "zoom webhook"
  - "webhook signature"
  - "x-zm-signature"
  - "event subscription"
  - "recording completed webhook"
---

# /setup-zoom-webhooks

Background reference for Zoom event delivery over HTTP. Start with a workflow skill, then use this file for verification, subscription, and delivery details.

## Prerequisites

- Zoom app with Event Subscriptions enabled
- Publicly reachable HTTPS endpoint to receive webhooks
- Webhook secret token for signature verification and URL validation

> **Need help with authentication?** See the **[zoom-oauth](../oauth/SKILL.md)** skill for OAuth setup.

## Quick Start

```javascript
// Express.js webhook handler
const crypto = require('crypto');

// Capture raw body for signature verification (avoid re-serializing JSON).
app.use(require('express').json({
  verify: (req, _res, buf) => { req.rawBody = buf; }
}));

app.post('/webhook', (req, res) => {
  // Verify webhook signature
  const signature = req.headers['x-zm-signature'];
  const timestamp = req.headers['x-zm-request-timestamp'];
  const body = req.rawBody ? req.rawBody.toString('utf8') : JSON.stringify(req.body);
  const payload = `v0:${timestamp}:${body}`;
  const hash = crypto.createHmac('sha256', WEBHOOK_SECRET)
    .update(payload).digest('hex');
  
  if (signature !== `v0=${hash}`) {
    return res.status(401).send('Invalid signature');
  }

  // Handle event
  const { event, payload } = req.body;
  console.log(`Received: ${event}`);
  
  res.status(200).send();
});
```
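
A valid signature shows the request was signed with your secret, but a captured request could still be replayed later. Because the timestamp is part of the signed message, one option is to reject stale values. A minimal sketch, assuming `x-zm-request-timestamp` is a Unix time in seconds; the `isFreshTimestamp` helper and the 300-second window are hypothetical choices, not Zoom-defined values.

```javascript
// Assumption: illustrative tolerance, not a Zoom-defined value.
const MAX_SKEW_SECONDS = 300;

// Hypothetical helper. Assumption: the header holds Unix time in seconds.
function isFreshTimestamp(header, nowMs = Date.now()) {
  // Reject missing or non-numeric headers.
  if (!/^\d+$/.test(header ?? '')) return false;

  // The absolute difference tolerates clock drift in either direction.
  const skewSeconds = Math.abs(nowMs / 1000 - Number(header));
  return skewSeconds <= MAX_SKEW_SECONDS;
}
```

Call it with `req.headers['x-zm-request-timestamp']` alongside the signature check and return `401` when it is false. Keep the server clock synchronized, or legitimate deliveries may be rejected.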

## Common Events

| Event | Description |
|-------|-------------|
| `meeting.started` | Meeting has started |
| `meeting.ended` | Meeting has ended |
| `meeting.participant_joined` | Participant has joined the meeting |
| `recording.completed` | Cloud recording is ready |
| `user.created` | New user has been added |
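
One way to route these events is a lookup table keyed on the `event` field. A minimal sketch: `handlers` and `dispatch` are hypothetical names, and the `payload.object.id` field is an assumption to check against the event reference for each event type.

```javascript
// Hypothetical handlers. Assumption: each payload exposes payload.object.id.
const handlers = new Map([
  ['meeting.started', (payload) => `meeting ${payload.object.id} started`],
  ['meeting.ended', (payload) => `meeting ${payload.object.id} ended`],
  ['recording.completed', (payload) => `recording ready for ${payload.object.id}`]
]);

// Hypothetical router: returns the handler's result, or null for unhandled events.
function dispatch({ event, payload }) {
  const handler = handlers.get(event);
  return handler ? handler(payload) : null;
}
```

Returning `null` instead of throwing lets the endpoint still answer `200` for subscribed events it does not handle, so they are not treated as failed deliveries.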

## Detailed References

- **[references/events.md](references/events.md)** - Complete event types reference
- **[references/verification.md](references/verification.md)** - Webhook URL validation
- **[references/subscriptions.md](references/subscriptions.md)** - Event subscriptions API
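
URL validation is a challenge-response check that the endpoint holds the secret token. A minimal sketch, assuming the challenge arrives as an `endpoint.url_validation` event carrying `payload.plainToken` and expects `plainToken` plus `encryptedToken` in reply; confirm these names in `references/verification.md`. The `buildValidationResponse` helper is hypothetical.

```javascript
const crypto = require('crypto');

// Hypothetical helper. Assumption: event and field names match Zoom's validation challenge.
function buildValidationResponse(body, secret) {
  // Not a validation challenge: let normal event handling continue.
  if (body.event !== 'endpoint.url_validation') return null;

  // Prove possession of the secret with a hex-encoded HMAC-SHA256 of the token.
  const { plainToken } = body.payload;
  const encryptedToken = crypto.createHmac('sha256', secret)
    .update(plainToken).digest('hex');

  return { plainToken, encryptedToken };
}
```

In the route, call it after the signature check and send a non-null result with `res.status(200).json(...)`.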

## Troubleshooting

- **[RUNBOOK.md](RUNBOOK.md)** - 5-minute preflight checks before deep debugging
- **[troubleshooting/common-issues.md](troubleshooting/common-issues.md)** - Signature verification, retries, URL validation

## Sample Repositories

### Official (by Zoom)

| Type | Repository | Stars |
|------|------------|-------|
| Node.js | [webhook-sample](https://github.com/zoom/webhook-sample) | 34 |
| PostgreSQL | [webhook-to-postgres](https://github.com/zoom/webhook-to-postgres) | 5 |
| Go/Fiber | [Go-Webhooks](https://github.com/zoom/Go-Webhooks) | - |
| Header Auth | [zoom-webhook-verification-headers](https://github.com/zoom/zoom-webhook-verification-headers) | - |

### Community

| Language | Repository | Description |
|----------|------------|-------------|
| Laravel | [binary-cats/laravel-webhooks](https://github.com/binary-cats/laravel-webhooks) | Laravel webhook handler |
| AWS Lambda | [splunk/zoom-webhook-to-hec](https://github.com/splunk/zoom-webhook-to-hec) | Serverless to Splunk HEC |
| Node.js | [Will4950/zoom-webhook-listener](https://github.com/Will4950/zoom-webhook-listener) | Webhook forwarder |
| Express+Redis | [ojusave/eventSubscriptionPlayground](https://github.com/ojusave/eventSubscriptionPlayground) | Socket.io + Redis |

### Multi-Language Samples (by tanchunsiong)

| Language | Repository |
|----------|------------|
| Node.js | [Zoom-Webhook-Signature-OAuth-and-REST-API-Development-Sample-In-NodeJS](https://github.com/tanchunsiong/Zoom-Webhook-Signature-OAuth-and-REST-API-Development-Sample-In-NodeJS) |
| C# | [Zoom-Webhook-Signature-OAuth-and-REST-API-Development-Sample-In-ASP.NET-Core-C-](https://github.com/tanchunsiong/Zoom-Webhook-Signature-OAuth-and-REST-API-Development-Sample-In-ASP.NET-Core-C-) |
| Java | [Zoom-Webhook-Signature-OAuth-and-REST-API-Development-Sample-In-Java-Spring-Boot](https://github.com/tanchunsiong/Zoom-Webhook-Signature-OAuth-and-REST-API-Development-Sample-In-Java-Spring-Boot) |
| Python | [Zoom-Webhook-Signature-OAuth-and-REST-API-Development-Sample-In-Python](https://github.com/tanchunsiong/Zoom-Webhook-Signature-OAuth-and-REST-API-Development-Sample-In-Python) |
| PHP | [Zoom-Webhook-Signature-OAuth-and-REST-API-Development-Sample-In-PHP](https://github.com/tanchunsiong/Zoom-Webhook-Signature-OAuth-and-REST-API-Development-Sample-In-PHP) |

**Full list**: See [general/references/community-repos.md](../general/references/community-repos.md)

## Resources

- **Webhook docs**: https://developers.zoom.us/docs/api/webhooks/
- **Event reference**: https://developers.zoom.us/docs/api/rest/reference/zoom-api/events/
- **Developer forum**: https://devforum.zoom.us/

## Environment Variables

- See [references/environment-variables.md](references/environment-variables.md) for standardized `.env` keys and where to find each value.
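
A missing secret is easier to diagnose at startup than on the first delivery. A minimal sketch: `requireEnv` is a hypothetical helper.

```javascript
// Hypothetical helper: returns a required variable, or throws if it is unset or blank.
function requireEnv(name, env = process.env) {
  const value = env[name]?.trim();
  if (!value) {
    throw new Error(`Missing required environment variable: ${name}`);
  }
  return value;
}
```

Call it once at startup, for example `const WEBHOOK_SECRET = requireEnv('ZOOM_WEBHOOK_SECRET');`. Trimming also removes stray whitespace from a copied token, which would otherwise change every computed HMAC.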
