# Zoom Webhooks Environment Variables

## Standard `.env` keys

| Variable | Required | Used for | Where to find |
| --- | --- | --- | --- |
| `ZOOM_WEBHOOK_SECRET` | Yes | HMAC signature verification for webhook payloads | Zoom Marketplace -> Event Subscriptions -> Secret Token |
| `WEBHOOK_SECRET_TOKEN` | No (alias) | Alternate name for the Secret Token held in `ZOOM_WEBHOOK_SECRET` | Same as above |
| `ZOOM_VERIFICATION_TOKEN` | Legacy only | Legacy endpoint verification | Legacy field in Zoom Marketplace (older app configurations) |
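
Because two keys can hold the same Secret Token, it helps to resolve them in one place. Below is a minimal sketch, assuming the `.env` values are already loaded into the process environment. The helper name `load_webhook_secret` is hypothetical, and checking `ZOOM_WEBHOOK_SECRET` before its alias is an assumed precedence order.

```python
import os
from typing import Mapping, Optional


def load_webhook_secret(env: Optional[Mapping[str, str]] = None) -> str:
    """Hypothetical helper: return the Secret Token from either supported key."""
    # Default to the process environment; accept a mapping for testing.
    source = os.environ if env is None else env

    # Assumption: the primary key wins when both keys are set.
    for name in ("ZOOM_WEBHOOK_SECRET", "WEBHOOK_SECRET_TOKEN"):
        value = source.get(name, "").strip()
        if value:  # Treat empty or whitespace-only values as unset.
            return value

    # ZOOM_VERIFICATION_TOKEN is deliberately not a fallback: it is legacy only.
    raise RuntimeError("Set ZOOM_WEBHOOK_SECRET (or WEBHOOK_SECRET_TOKEN)")
```

Calling this once at startup makes a missing secret fail immediately instead of on the first incoming webhook.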

## Notes

- Prefer `ZOOM_WEBHOOK_SECRET` (the Secret Token) over the legacy `ZOOM_VERIFICATION_TOKEN` for current implementations.
- Keep the webhook secret in server-side secret storage only; anyone who holds it can forge valid signatures.
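
The following sketch shows how a server could use the Secret Token for HMAC signature verification. It assumes HMAC-SHA256, a signed message of the form `v0:{timestamp}:{raw body}`, a signature of the form `v0={hex digest}`, and the request headers `x-zm-request-timestamp` and `x-zm-signature`. Confirm these details against Zoom's current webhook documentation. The function names are hypothetical.

```python
import hashlib
import hmac


def compute_signature(secret: str, timestamp: str, raw_body: bytes) -> str:
    """Hypothetical helper: build the expected signature for one request."""
    # Assumption: the signed message is "v0:{timestamp}:{raw body}".
    message = b"v0:" + timestamp.encode("utf-8") + b":" + raw_body
    # Assumption: HMAC-SHA256, hex-encoded, with a "v0=" prefix.
    digest = hmac.new(secret.encode("utf-8"), message, hashlib.sha256).hexdigest()
    return f"v0={digest}"


def verify_signature(
    secret: str, timestamp: str, raw_body: bytes, signature: str
) -> bool:
    """Hypothetical helper: check a received signature against the secret.

    Assumption: `timestamp` comes from the x-zm-request-timestamp header and
    `signature` comes from the x-zm-signature header.
    """
    expected = compute_signature(secret, timestamp, raw_body)
    # Constant-time comparison avoids leaking how many leading bytes matched.
    return hmac.compare_digest(expected.encode("utf-8"), signature.encode("utf-8"))
```

The sketch takes the body as raw bytes because parsing and re-serializing JSON can change whitespace or key order, which changes the digest. It does not reject stale timestamps, so replay protection would need a separate check.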
