# Webhooks - Events

Complete reference of Zoom webhook events.

## Overview

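Zoom sends webhook events when actions occur on meetings, recordings, users, webinars, and other resources. The event names listed here follow the pattern `<resource>.<action>`, for example `meeting.started`.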

## Meeting Events

| Event | Description |
|-------|-------------|
| `meeting.created` | Meeting created |
| `meeting.updated` | Meeting updated |
| `meeting.deleted` | Meeting deleted |
| `meeting.started` | Meeting started |
| `meeting.ended` | Meeting ended |
| `meeting.participant_joined` | Participant joined |
| `meeting.participant_left` | Participant left |
| `meeting.sharing_started` | Screen share started |
| `meeting.sharing_ended` | Screen share ended |
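
The meeting events above can be folded into a small per-meeting state. This is a minimal sketch, assuming each event is processed once and in order; `MeetingState` and `apply_meeting_event` are hypothetical names, not part of any Zoom SDK.

```python
from dataclasses import dataclass


@dataclass
class MeetingState:
    """Hypothetical state tracked for one meeting."""
    live: bool = False
    participants: int = 0
    sharing: bool = False


def apply_meeting_event(state: MeetingState, event: str) -> MeetingState:
    """Update state in place. Assumes in-order, once-only processing."""
    if event == "meeting.started":
        state.live = True
    elif event == "meeting.ended":
        # Reset everything: nobody is present or sharing after the end.
        state.live, state.participants, state.sharing = False, 0, False
    elif event == "meeting.participant_joined":
        state.participants += 1
    elif event == "meeting.participant_left":
        # Clamp at zero in case a join event was missed.
        state.participants = max(0, state.participants - 1)
    elif event == "meeting.sharing_started":
        state.sharing = True
    elif event == "meeting.sharing_ended":
        state.sharing = False
    # created, updated, and deleted leave the live state unchanged here.
    return state
```

A plain counter drifts if an event is processed twice, so tracking a set of participant identifiers is likely safer when duplicates are possible.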

## Recording Events

| Event | Description |
|-------|-------------|
| `recording.started` | Recording started |
| `recording.stopped` | Recording stopped |
| `recording.paused` | Recording paused |
| `recording.resumed` | Recording resumed |
| `recording.completed` | Recording ready for download |
| `recording.trashed` | Recording moved to trash |
| `recording.deleted` | Recording permanently deleted |
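
Per the table above, `recording.completed` (not `recording.stopped`) signals that a recording is ready for download. The sketch below maps each event to a local status; the status labels, `RECORDING_STATUS`, and `should_download` are assumptions made for illustration.

```python
# Hypothetical local status labels, one per recording event.
RECORDING_STATUS = {
    "recording.started": "recording",
    "recording.resumed": "recording",
    "recording.paused": "paused",
    "recording.stopped": "stopped",  # recording paused or ended
    "recording.completed": "ready",  # ready for download
    "recording.trashed": "trashed",
    "recording.deleted": "deleted",
}


def should_download(event: str) -> bool:
    """Hypothetical helper: True only for the event that maps to "ready"."""
    # .get returns None for unknown events, so they never trigger a download.
    return RECORDING_STATUS.get(event) == "ready"
```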

## User Events

| Event | Description |
|-------|-------------|
| `user.created` | User created |
| `user.updated` | User updated |
| `user.deleted` | User deleted |
| `user.activated` | User activated |
| `user.deactivated` | User deactivated |
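
One possible use of the user events above is keeping a local mirror of account users. This sketch assumes the caller has already extracted a user identifier from the payload, and it records no status for a newly created user until `user.activated` or `user.deactivated` arrives; `sync_user` is a hypothetical helper.

```python
def sync_user(users: dict[str, bool | None], event: str, user_id: str) -> None:
    """Hypothetical helper: maintain a user_id -> is_active mapping."""
    if event == "user.created":
        # None means no status recorded yet. setdefault keeps any
        # existing flag instead of overwriting it.
        users.setdefault(user_id, None)
    elif event == "user.activated":
        users[user_id] = True
    elif event == "user.deactivated":
        # The user stays in the mirror but is marked inactive.
        users[user_id] = False
    elif event == "user.deleted":
        # Remove the entry; the default avoids a KeyError for unknown users.
        users.pop(user_id, None)
    # user.updated is ignored because this mirror stores no profile fields.
```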

## Webinar Events

| Event | Description |
|-------|-------------|
| `webinar.created` | Webinar created |
| `webinar.updated` | Webinar updated |
| `webinar.deleted` | Webinar deleted |
| `webinar.started` | Webinar started |
| `webinar.ended` | Webinar ended |
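
These webinar events use the same action names as the matching meeting events, so one handler can cover both by splitting the event name at the dot. A minimal sketch, where `track_live` and the `(resource, id)` key are assumptions for illustration:

```python
def track_live(live: set[tuple[str, str]], event: str, object_id: str) -> None:
    """Hypothetical helper: record which meetings and webinars are running."""
    # "webinar.started" splits into resource "webinar" and action "started".
    resource, _, action = event.partition(".")
    if resource not in ("meeting", "webinar"):
        return  # ignore user.*, recording.*, and other resources

    # Include the resource in the key so meetings and webinars stay separate.
    key = (resource, object_id)
    if action == "started":
        live.add(key)
    elif action in ("ended", "deleted"):
        live.discard(key)  # no error if the key is absent
```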

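## Event Payload Structure

The example below shows a `meeting.started` event with placeholder values. The fields inside `payload.object` vary by event type.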

```json
{
  "event": "meeting.started",
  "event_ts": 1234567890,
  "payload": {
    "account_id": "account_id",
    "object": {
      "id": "meeting_id",
      "topic": "Meeting Topic",
      "host_id": "host_user_id",
      "start_time": "2024-01-15T10:00:00Z"
    }
  }
}
```
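
A receiver can route on the top-level `event` field and pass `payload.object` to a handler. This is a minimal sketch against the structure above; `HANDLERS`, `dispatch`, and `on_meeting_started` are hypothetical names, and request verification is left out and assumed to happen before `dispatch` is called.

```python
import json
from typing import Any, Callable, Optional

Handler = Callable[[dict[str, Any]], str]


def on_meeting_started(obj: dict[str, Any]) -> str:
    """Hypothetical handler: summarize the meeting that started."""
    return f"{obj['topic']} started at {obj['start_time']}"


# Hypothetical routing table from event name to handler.
HANDLERS: dict[str, Handler] = {
    "meeting.started": on_meeting_started,
}


def dispatch(raw_body: str) -> Optional[str]:
    """Parse a webhook body (assumed already verified) and run its handler."""
    message = json.loads(raw_body)
    handler = HANDLERS.get(message["event"])
    if handler is None:
        return None  # skip events that have no registered handler
    return handler(message["payload"]["object"])
```

Returning `None` for unknown events lets you subscribe to new event types before their handlers exist.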

## Resources

- **Events reference**: https://developers.zoom.us/docs/api/rest/reference/zoom-api/events/
