# Signature Verification

Webhook URL validation and request signature verification are both documented in `verification.md`.

- See: [verification.md](verification.md)

