# Webhooks - Subscriptions

Configure webhook event subscriptions for real-time notifications.

## Overview

A subscription tells Zoom which events to send and which endpoint to send them to. This enables:
- Real-time meeting tracking (started, ended, participant changes)
- Automated recording processing pipelines
- User lifecycle management
- Skill chaining (REST API calls combined with event-driven workflows)

## Configuring Subscriptions

### Method 1: Via Marketplace Portal (Recommended for Setup)

1. Go to your app in [Marketplace](https://marketplace.zoom.us/)
2. Navigate to **Feature** → **Event Subscriptions**
3. Add subscription name and endpoint URL
4. Select events to subscribe to
5. Save and activate
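
When you validate the endpoint URL in the portal, Zoom sends an `endpoint.url_validation` event containing a `plainToken`, and expects that token back along with its HMAC-SHA256 hash. A minimal sketch of building that reply; the function name and sample values are hypothetical:

```javascript
const crypto = require('crypto');

// Hypothetical helper: build the JSON reply for an endpoint.url_validation event
function buildValidationResponse(body, secretToken) {
  const { plainToken } = body.payload;
  const encryptedToken = crypto
    .createHmac('sha256', secretToken) // keyed with the app's secret token
    .update(plainToken)
    .digest('hex');
  return { plainToken, encryptedToken };
}

// Sample values for illustration only
const validationEvent = {
  event: 'endpoint.url_validation',
  payload: { plainToken: 'sample-plain-token' }
};
console.log(buildValidationResponse(validationEvent, 'sample-secret'));
```

Return this object as JSON with a `200` status from the same route that receives your events.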

### Method 2: Via API (Programmatic Management)

Use the Webhook Subscriptions API to create, read, and update subscriptions from code. Paths are relative to `https://api.zoom.us/v2`.

#### Create Subscription

```http
POST /webhooks/options
```

```json
{
  "notification_endpoint_url": "https://your-server.com/zoom/webhook",
  "events": [
    "meeting.started",
    "meeting.ended",
    "meeting.participant_joined",
    "recording.completed"
  ]
}
```

#### Get Subscription

```http
GET /webhooks/options
```

**Response:**
```json
{
  "notification_endpoint_url": "https://your-server.com/zoom/webhook",
  "events": [
    "meeting.started",
    "meeting.ended",
    "meeting.participant_joined",
    "recording.completed"
  ]
}
```

#### Update Subscription

```http
PATCH /webhooks/options
```

```json
{
  "events": [
    "meeting.started",
    "meeting.ended",
    "recording.completed",
    "user.created"
  ]
}
```
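
One pattern is to read the current list first and send the merged result. A minimal sketch with a hypothetical `mergeEvents` helper, starting from the GET response above:

```javascript
// Hypothetical helper: apply additions and removals to the current event list
function mergeEvents(current, { add = [], remove = [] } = {}) {
  const events = new Set([...current, ...add]); // Set drops duplicates, keeps order
  for (const event of remove) {
    events.delete(event);
  }
  return [...events];
}

const currentEvents = [
  'meeting.started',
  'meeting.ended',
  'meeting.participant_joined',
  'recording.completed'
];

// The body carries the merged event list
const patchBody = {
  events: mergeEvents(currentEvents, {
    add: ['user.created'],
    remove: ['meeting.participant_joined']
  })
};
console.log(JSON.stringify(patchBody, null, 2));
```

The result matches the update body above, and no event is left out of the merged list unless it is named in `remove`.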

### Subscription Settings

| Setting | Description | Required |
|---------|-------------|----------|
| **notification_endpoint_url** | Your HTTPS endpoint (must be publicly accessible) | Yes |
| **events** | Array of event types to subscribe to | Yes |
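
Both required settings can be checked locally before a request is sent. A minimal sketch with a hypothetical `validateSubscription` helper; it does not test whether the endpoint is publicly reachable:

```javascript
// Hypothetical helper: return a list of problems (empty when the settings look valid)
function validateSubscription(settings) {
  const errors = [];

  let url = null;
  try {
    url = new URL(settings.notification_endpoint_url);
  } catch {
    // Missing or malformed URL: reported by the check below
  }
  if (!url || url.protocol !== 'https:') {
    errors.push('notification_endpoint_url must be an HTTPS URL');
  }

  const { events } = settings;
  const validEvents =
    Array.isArray(events) &&
    events.every((event) => typeof event === 'string');
  if (!validEvents) {
    errors.push('events must be an array of strings');
  }

  return errors;
}

console.log(validateSubscription({
  notification_endpoint_url: 'http://your-server.com/zoom/webhook',
  events: ['meeting.started']
}));
```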

## Event Categories

### Meeting Events
| Event | Trigger |
|-------|---------|
| `meeting.created` | Meeting scheduled |
| `meeting.updated` | Meeting settings changed |
| `meeting.deleted` | Meeting deleted |
| `meeting.started` | Meeting begins |
| `meeting.ended` | Meeting ends |
| `meeting.participant_joined` | Participant joins |
| `meeting.participant_left` | Participant leaves |
| `meeting.sharing_started` | Screen share begins |
| `meeting.sharing_ended` | Screen share ends |

### Recording Events
| Event | Trigger |
|-------|---------|
| `recording.started` | Cloud recording begins |
| `recording.stopped` | Cloud recording paused/stopped |
| `recording.paused` | Cloud recording paused |
| `recording.resumed` | Cloud recording resumed |
| `recording.completed` | Recording processed and available |
| `recording.trashed` | Recording moved to trash |
| `recording.deleted` | Recording permanently deleted |
| `recording.recovered` | Recording restored from trash |

### User Events
| Event | Trigger |
|-------|---------|
| `user.created` | New user added |
| `user.updated` | User details changed |
| `user.deleted` | User removed |
| `user.deactivated` | User deactivated |
| `user.activated` | User activated |

### Webinar Events
| Event | Trigger |
|-------|---------|
| `webinar.created` | Webinar scheduled |
| `webinar.started` | Webinar begins |
| `webinar.ended` | Webinar ends |
| `webinar.registration_created` | New registration |
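
Every event name in the tables above follows a `category.action` pattern, so a handler can match an exact event first and fall back to its category. A minimal sketch; `dispatch` and the registered handlers are hypothetical:

```javascript
// Hypothetical dispatcher: try the exact event name, then its category prefix
function dispatch(body, handlers) {
  const [category] = body.event.split('.');
  const handler = handlers.get(body.event) ?? handlers.get(category);
  if (!handler) {
    return false; // nothing registered for this event
  }
  handler(body.event, body.payload);
  return true;
}

const log = [];
const handlers = new Map([
  ['recording.completed', () => log.push('start download')],
  ['recording', (event) => log.push(`recording change: ${event}`)]
]);

dispatch({ event: 'recording.completed', payload: {} }, handlers);
dispatch({ event: 'recording.paused', payload: {} }, handlers);
console.log(log); // [ 'start download', 'recording change: recording.paused' ]
```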

## Subscription Object Schema

```json
{
  "notification_endpoint_url": "string (HTTPS URL)",
  "events": ["array of event type strings"],
  "secret_token": "string (for signature verification)"
}
```

## Code Examples

### JavaScript - Express Webhook Handler with Signature Verification

```javascript
const express = require('express');
const crypto = require('crypto');
const axios = require('axios');

const app = express();
app.use(express.json());

// Verify webhook signature
function verifyWebhookSignature(req, secret) {
  const message = `v0:${req.headers['x-zm-request-timestamp']}:${JSON.stringify(req.body)}`;
  const hashForVerify = crypto
    .createHmac('sha256', secret)
    .update(message)
    .digest('hex');
  
  const signature = `v0=${hashForVerify}`;
  return signature === req.headers['x-zm-signature'];
}

// Handle webhook events
app.post('/zoom/webhook', (req, res) => {
  const WEBHOOK_SECRET = process.env.ZOOM_WEBHOOK_SECRET;
  
  if (!verifyWebhookSignature(req, WEBHOOK_SECRET)) {
    return res.status(401).send('Unauthorized');
  }
  
  const { event, payload } = req.body;
  
  switch (event) {
    case 'meeting.started':
      console.log(`Meeting started: ${payload.object.topic}`);
      break;
    case 'meeting.ended':
      console.log(`Meeting ended: ${payload.object.uuid}`);
      break;
    case 'recording.completed':
      processRecording(payload.object);
      break;
  }
  
  res.status(200).send('OK');
});
```
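
To exercise the signature check without waiting for a real event, you can sign a sample payload with the same `v0:{timestamp}:{body}` message format. A minimal sketch; `signTestRequest`, the sample values, and the seconds-based timestamp are assumptions:

```javascript
const crypto = require('crypto');

// Hypothetical helper: produce headers and a body that pass the signature check
// Assumption: the timestamp is in seconds (the check only needs it to match the header)
function signTestRequest(event, secret, timestamp = Math.floor(Date.now() / 1000)) {
  const body = JSON.stringify(event);
  const hash = crypto
    .createHmac('sha256', secret)
    .update(`v0:${timestamp}:${body}`)
    .digest('hex');

  return {
    body,
    headers: {
      'content-type': 'application/json',
      'x-zm-request-timestamp': String(timestamp),
      'x-zm-signature': `v0=${hash}`
    }
  };
}

const request = signTestRequest(
  { event: 'meeting.started', payload: { object: { topic: 'Team Standup' } } },
  'sample-secret'
);
console.log(request.headers);
```

With the server running on port 3000 and `ZOOM_WEBHOOK_SECRET` set to the same secret, send it with `fetch('http://localhost:3000/zoom/webhook', { method: 'POST', ...request })` (Node.js 18+). Changing a value in the body after signing should produce a `401`.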

### JavaScript - Manage Subscriptions via API

```javascript
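const axios = require('axios');

// Send the list of events the subscription should receive
async function updateWebhookSubscription(accessToken, events) {
  const response = await axios.patch(
    'https://api.zoom.us/v2/webhooks/options',
    { events },
    {
      headers: {
        'Authorization': `Bearer ${accessToken}`,
        'Content-Type': 'application/json'
      }
    }
  );
  return response.data;
}

async function main() {
  // Hypothetical variable name: supply your OAuth access token here
  const token = process.env.ZOOM_ACCESS_TOKEN;

  // Add new events, listing the existing ones alongside them
  await updateWebhookSubscription(token, [
    'meeting.started',
    'meeting.ended',
    'recording.completed',
    'user.created',  // New event
    'user.deleted'   // New event
  ]);
}

main().catch(console.error);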
```

## Multiple Subscriptions

You can create multiple subscriptions to:
- Send different events to different endpoints
- Separate production and development endpoints
- Organize by event type
- Route events to different microservices
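
One way to plan this split is to map each event category to an endpoint and generate one subscription object per endpoint. A minimal sketch; `buildSubscriptions` and the endpoint paths are hypothetical:

```javascript
// Hypothetical helper: group events into one subscription object per endpoint
function buildSubscriptions(events, endpointByCategory) {
  const eventsByEndpoint = new Map();

  for (const event of events) {
    const [category] = event.split('.');
    const url = endpointByCategory.get(category);
    if (!url) {
      throw new Error(`No endpoint configured for ${event}`);
    }
    if (!eventsByEndpoint.has(url)) {
      eventsByEndpoint.set(url, []);
    }
    eventsByEndpoint.get(url).push(event);
  }

  return [...eventsByEndpoint].map(([url, list]) => ({
    notification_endpoint_url: url,
    events: list
  }));
}

// Hypothetical service endpoints
const endpoints = new Map([
  ['meeting', 'https://your-server.com/zoom/meetings'],
  ['recording', 'https://your-server.com/zoom/recordings']
]);

const subscriptions = buildSubscriptions(
  ['meeting.started', 'recording.completed', 'meeting.ended'],
  endpoints
);
console.log(subscriptions);
```

Throwing on an unmapped category surfaces a missing route at setup time instead of silently leaving the event unsubscribed.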

## Skill Chaining

Webhooks are commonly combined with REST API in skill chains:

| Chain | Pattern | Use Case |
|-------|---------|----------|
| REST API → Webhooks | Create meeting, subscribe to events | Track meeting lifecycle |
| Webhooks → REST API | Receive event, fetch details | Recording download on completion |
| Users API → Webhooks | Create user, subscribe to user events | User lifecycle tracking |

**Example: Meeting creation with event tracking**
```javascript
// Step 1: Subscribe to meeting events (one-time setup)
await updateWebhookSubscription(token, ['meeting.started', 'meeting.ended']);

// Step 2: Create meeting via REST API
const meeting = await createMeeting(token, { topic: 'Team Standup', type: 2 });

// Step 3: When meeting.started webhook arrives, track it
// Step 4: When meeting.ended webhook arrives, process attendance
```
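
Steps 3 and 4 can be sketched as an in-memory tracker keyed by meeting UUID. It assumes the subscription also includes `meeting.participant_joined` and that the participant's name is at `payload.object.participant.user_name`; `createMeetingTracker` is hypothetical:

```javascript
// Hypothetical tracker: collects attendees and returns a summary when the meeting ends
function createMeetingTracker() {
  const attendeesByMeeting = new Map();

  // Create the entry on first use, in case a join event arrives before meeting.started
  function attendeesFor(uuid) {
    if (!attendeesByMeeting.has(uuid)) {
      attendeesByMeeting.set(uuid, new Set());
    }
    return attendeesByMeeting.get(uuid);
  }

  return function handle({ event, payload }) {
    const { uuid } = payload.object;
    switch (event) {
      case 'meeting.started':
        attendeesFor(uuid);
        return null;
      case 'meeting.participant_joined':
        // Assumed field path for the participant's display name
        attendeesFor(uuid).add(payload.object.participant.user_name);
        return null;
      case 'meeting.ended': {
        const attendees = [...attendeesFor(uuid)];
        attendeesByMeeting.delete(uuid);
        return { uuid, attendees };
      }
      default:
        return null;
    }
  };
}

const track = createMeetingTracker();
track({ event: 'meeting.started', payload: { object: { uuid: 'm1' } } });
track({
  event: 'meeting.participant_joined',
  payload: { object: { uuid: 'm1', participant: { user_name: 'Ana' } } }
});
const summary = track({ event: 'meeting.ended', payload: { object: { uuid: 'm1' } } });
console.log(summary); // { uuid: 'm1', attendees: [ 'Ana' ] }
```

Display names are not unique and in-memory state is lost on restart, so a production version would key on a participant identifier and use persistent storage.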

See [meeting-details-with-events.md](../../general/use-cases/meeting-details-with-events.md) for complete skill chaining patterns.

## Testing Webhooks

1. **Local development**: Use [ngrok](https://ngrok.com/) to expose local endpoint
   ```bash
   ngrok http 3000
   ```
2. **Webhook logs**: Check Marketplace portal → App → Webhooks → Logs
3. **Test endpoint**: Validate signature handling before going live
4. **Retry behavior**: Zoom retries failed webhooks (5xx responses) up to 3 times

## Required Scopes

| Scope | Operations |
|-------|------------|
| `webhook:read:admin` | View webhook settings |
| `webhook:write:admin` | Modify webhook settings |
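
Checking the granted scopes before calling the API gives a clearer error than a rejected request. A minimal sketch, assuming the token response lists scopes as a space-delimited `scope` string (the OAuth 2.0 convention); `missingScopes` is hypothetical:

```javascript
// Hypothetical helper: list required scopes that were not granted
function missingScopes(grantedScopeString, required) {
  // Assumption: scopes are separated by whitespace
  const granted = new Set(grantedScopeString.split(/\s+/));
  return required.filter((scope) => !granted.has(scope));
}

const missing = missingScopes('webhook:read:admin', [
  'webhook:read:admin',
  'webhook:write:admin'
]);
console.log(missing); // [ 'webhook:write:admin' ]
```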

## Resources

- **Webhooks overview**: https://developers.zoom.us/docs/api/rest/webhook-reference/
- **Event types**: https://developers.zoom.us/docs/api/rest/reference/zoom-api/events/
- **Signature verification**: See [signature-verification.md](signature-verification.md)
