# Webhooks - Verification

Verify webhook authenticity and handle URL validation.

## Overview

Zoom provides two verification mechanisms:
1. **URL Validation** - Prove that you control the endpoint when you configure it
2. **Request Signature** - Confirm that each incoming webhook request came from Zoom

## URL Validation

When you configure a webhook endpoint, Zoom sends a validation request:

```json
{
  "event": "endpoint.url_validation",
  "payload": {
    "plainToken": "random_token_string"
  }
}
```

### Response Required

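Compute an HMAC-SHA256 of `plainToken`, keyed with your webhook secret token, and respond with both the original token and the hex-encoded hash (`encryptedToken`):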

```javascript
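const crypto = require('crypto');
const express = require('express');

// Assumption: the secret is read from the environment; the variable name is illustrative.
const WEBHOOK_SECRET_TOKEN = process.env.ZOOM_WEBHOOK_SECRET_TOKEN;

const app = express();
app.use(express.json()); // Parses the JSON request body into req.body

app.post('/webhook', (req, res) => {
  const { event, payload } = req.body;

  if (event === 'endpoint.url_validation') {
    // HMAC-SHA256 of the plain token, keyed with the webhook secret, hex-encoded
    const hashForValidation = crypto
      .createHmac('sha256', WEBHOOK_SECRET_TOKEN)
      .update(payload.plainToken)
      .digest('hex');

    // Echo the plain token back together with its hash
    return res.json({
      plainToken: payload.plainToken,
      encryptedToken: hashForValidation
    });
  }

  // Handle other events...
  res.status(200).send();
});

// Assumption: the port is illustrative.
app.listen(process.env.PORT || 3000);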
```
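The hashing step can be pulled out of the route handler so it can be exercised without a server. This is a minimal sketch: the `buildValidationResponse` helper, its input check, and the example secret are hypothetical and are not part of Zoom's API.

```javascript
const crypto = require('crypto');

// Hypothetical helper: builds the response body for an endpoint.url_validation event.
function buildValidationResponse(plainToken, secretToken) {
  if (typeof plainToken !== 'string' || plainToken.length === 0) {
    throw new TypeError('plainToken must be a non-empty string');
  }

  // HMAC-SHA256 of the token, keyed with the secret, hex-encoded
  const encryptedToken = crypto
    .createHmac('sha256', secretToken)
    .update(plainToken)
    .digest('hex');

  return { plainToken, encryptedToken };
}

// Placeholder secret for illustration only
const response = buildValidationResponse('random_token_string', 'example_secret_token');
console.log(response);
```

Despite its name, `encryptedToken` is a keyed hash rather than ciphertext: it is always 64 hex characters and cannot be decrypted back into the token.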

## Request Signature Verification

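Verify that each webhook request came from Zoom by recomputing its signature from the request timestamp and body, then comparing the result with the signature header.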

### Headers

| Header | Description |
|--------|-------------|
| `x-zm-signature` | Request signature: `v0=` followed by the hex-encoded HMAC-SHA256 hash |
| `x-zm-request-timestamp` | Request timestamp, included in the signed message |
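To see how the two headers relate, or to send signed requests to your own endpoint during local testing, you can generate them yourself. This sketch reuses the `v0:{timestamp}:{body}` message format from the verification code in this document; the `signTestRequest` helper, the event name, the secret, and the use of Unix seconds for the timestamp are assumptions.

```javascript
const crypto = require('crypto');

// Hypothetical test helper: returns the two headers for a given raw body.
function signTestRequest(rawBody, timestamp, secretToken) {
  // The timestamp is part of the signed message, so changing it changes the signature
  const message = `v0:${timestamp}:${rawBody}`;
  const hash = crypto
    .createHmac('sha256', secretToken)
    .update(message)
    .digest('hex');

  return {
    'x-zm-signature': `v0=${hash}`,
    'x-zm-request-timestamp': String(timestamp)
  };
}

// Placeholder event name and secret; Unix seconds is an assumption
const rawBody = JSON.stringify({ event: 'example.event', payload: {} });
const headers = signTestRequest(rawBody, Math.floor(Date.now() / 1000), 'example_secret_token');
console.log(headers);
```

Send `rawBody` unchanged with these headers; any edit to the body after signing invalidates the signature.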

### Verification Code

```javascript
const crypto = require('crypto');

function verifyWebhook(req) {
  const signature = req.headers['x-zm-signature'];
  const timestamp = req.headers['x-zm-request-timestamp'];
  // Prefer raw body bytes captured by your framework to avoid JSON re-serialization mismatches.
  const body = req.rawBody ? req.rawBody.toString('utf8') : JSON.stringify(req.body);
  
  const message = `v0:${timestamp}:${body}`;
  const hash = crypto
    .createHmac('sha256', WEBHOOK_SECRET_TOKEN)
    .update(message)
    .digest('hex');
  
  const expectedSignature = `v0=${hash}`;
  
  return signature === expectedSignature;
}
```
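`verifyWebhook` prefers `req.rawBody`, but Express does not set that property by default. The sketch below shows one way to capture it and why it matters: a body that is parsed and re-serialized can differ from the bytes that were signed. The `captureRawBody` and `hmacHex` helpers, the sample body, the timestamp, and the secret are hypothetical.

```javascript
const crypto = require('crypto');

// Hypothetical hook: keeps the unparsed body Buffer on the request object
function captureRawBody(req, res, buf) {
  req.rawBody = buf;
}

// Hypothetical helper: hex-encoded HMAC-SHA256
function hmacHex(secretToken, message) {
  return crypto.createHmac('sha256', secretToken).update(message).digest('hex');
}

// Illustrative body containing whitespace that JSON.stringify will not reproduce
const wireBody = '{ "event": "example.event", "payload": {} }';
const req = {};
captureRawBody(req, null, Buffer.from(wireBody, 'utf8'));
req.body = JSON.parse(wireBody);

// Placeholder secret and timestamp
const secret = 'example_secret_token';
const timestamp = '1700000000';

const rawHash = hmacHex(secret, `v0:${timestamp}:${req.rawBody.toString('utf8')}`);
const reserializedHash = hmacHex(secret, `v0:${timestamp}:${JSON.stringify(req.body)}`);

console.log(rawHash === reserializedHash); // false: same JSON value, different bytes
```

In Express, the hook can be registered with `app.use(express.json({ verify: captureRawBody }))`; the `verify` option receives the raw body as a `Buffer` before parsing.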

## Security Best Practices

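1. Verify the signature on every request before acting on its payload
2. Reject requests with a stale `x-zm-request-timestamp` to limit replay attacks
3. Use HTTPS endpoints only
4. Keep the webhook secret token out of source control, logs, and client-side code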
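The signature and timestamp checks can be combined into one framework-independent handler. This is a minimal sketch that reads the timestamp header as Unix seconds and uses a five-minute window. The `handleWebhook` and `isFresh` functions and their return shapes are hypothetical.

```javascript
const crypto = require('crypto');

// A 5-minute tolerance; tune this for your clock skew
const MAX_AGE_SECONDS = 300;

function hmacHex(secretToken, message) {
  return crypto.createHmac('sha256', secretToken).update(message).digest('hex');
}

// The header holds Unix seconds
function isFresh(timestamp, nowSeconds) {
  const sentAt = Number(timestamp);
  return Number.isFinite(sentAt) && Math.abs(nowSeconds - sentAt) <= MAX_AGE_SECONDS;
}

// Hypothetical handler: returns the status to send back
function handleWebhook(headers, rawBody, secretToken, nowSeconds) {
  const signature = headers['x-zm-signature'];
  const timestamp = headers['x-zm-request-timestamp'];

  // Reject missing headers and timestamps outside the window
  if (!signature || !timestamp || !isFresh(timestamp, nowSeconds)) {
    return { status: 401 };
  }

  // Compare signatures in constant time (lengths must match first)
  const expected = Buffer.from(`v0=${hmacHex(secretToken, `v0:${timestamp}:${rawBody}`)}`);
  const received = Buffer.from(signature);
  if (received.length !== expected.length || !crypto.timingSafeEqual(received, expected)) {
    return { status: 401 };
  }

  // Parse and act on the payload only after it is authenticated
  const { event, payload } = JSON.parse(rawBody);

  return { status: 200 };
}
```

The timestamp window narrows replays but does not stop one that arrives inside the window.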

## Resources

- **Webhook verification**: https://developers.zoom.us/docs/api/rest/webhook-reference/#verify-webhook-events
