# Common Issues

Quick diagnostics for Zoom Webhooks integrations.

## Signature Verification Fails (401 / "Invalid signature")

**Common causes**:
- You are computing the HMAC over a **re-serialized** body, whose whitespace or key order differs from the bytes Zoom signed.
- You are using the wrong secret (the OAuth client secret instead of the webhook secret token).
- You are not building the signed message exactly as `v0:{timestamp}:{body}`.

**Fix**:
- Verify signatures against the exact raw request body bytes (capture the raw body before any JSON parsing).
- Validate both `x-zm-signature` and `x-zm-request-timestamp`, and reject stale timestamps to protect against replay attacks.
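
A minimal sketch of these checks, assuming the signature is an HMAC-SHA256 hex digest sent as `v0={digest}` and the timestamp header is in Unix seconds. The function name `verify_zoom_signature` and the 5-minute tolerance are illustrative choices, not Zoom requirements.

```python
import hashlib
import hmac
import time
from typing import Optional

# Assumption: a 5-minute window; tune it to your own replay policy.
MAX_SKEW_SECONDS = 300


def verify_zoom_signature(  # hypothetical helper name
    raw_body: bytes,
    timestamp: Optional[str],  # x-zm-request-timestamp header
    signature: Optional[str],  # x-zm-signature header
    secret_token: str,  # webhook secret token, not the OAuth client secret
    now: Optional[float] = None,
) -> bool:
    # Reject requests that are missing either header.
    if not timestamp or not signature:
        return False

    # Assumption: the timestamp is an integer number of Unix seconds.
    try:
        sent_at = int(timestamp)
    except ValueError:
        return False

    # Replay protection: reject timestamps too far from the current time.
    current = time.time() if now is None else now
    if abs(current - sent_at) > MAX_SKEW_SECONDS:
        return False

    # Build v0:{timestamp}:{body} from the raw bytes, never re-serialized JSON.
    message = b"v0:" + timestamp.encode() + b":" + raw_body
    digest = hmac.new(secret_token.encode(), message, hashlib.sha256).hexdigest()

    # Assumption: the header value has the form v0={hex digest}.
    expected = f"v0={digest}"

    # Constant-time comparison avoids leaking how many characters matched.
    return hmac.compare_digest(expected.encode(), signature.encode())
```

Taking `raw_body` as `bytes` makes it harder to pass a parsed and re-serialized object by accident: a single extra space changes the digest.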

See: [verification.md](../references/verification.md)

## Timeouts / Retries / Duplicate Events

**Symptom**: Zoom retries delivery, and you process the same event multiple times.

**Fix**:
- Respond fast (acknowledge ASAP, then enqueue work).
- Make handlers idempotent (dedupe by event ID/timestamp + payload identifiers).
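
One way to combine fast acknowledgment with deduplication is sketched below. It assumes the body has `event`, `event_ts`, and `payload` fields and that a retry repeats them unchanged; it hashes the whole payload rather than picking individual identifiers. The names `dedupe_key`, `handle_webhook`, and `drain` are hypothetical.

```python
import hashlib
import json
import queue
import threading
from typing import Callable

work_queue: "queue.Queue[dict]" = queue.Queue()
_seen: set = set()  # in-memory only: lost on restart, never expires
_seen_lock = threading.Lock()


def dedupe_key(event: dict) -> str:  # hypothetical helper
    # Assumption: retries resend the same event, event_ts, and payload values.
    payload = json.dumps(event.get("payload"), sort_keys=True)
    raw = f"{event.get('event')}|{event.get('event_ts')}|{payload}"
    return hashlib.sha256(raw.encode()).hexdigest()


def handle_webhook(raw_body: bytes) -> int:  # hypothetical handler
    """Return the HTTP status to send; assumes the signature is already verified."""
    event = json.loads(raw_body)
    key = dedupe_key(event)

    # Check and record under one lock so concurrent retries cannot both pass.
    with _seen_lock:
        if key in _seen:
            return 200  # acknowledge duplicates so they are not retried again
        _seen.add(key)

    work_queue.put(event)  # defer the slow work
    return 200


def drain(process: Callable[[dict], None]) -> None:  # hypothetical worker step
    """Process every queued event, outside the request path."""
    while True:
        try:
            event = work_queue.get_nowait()
        except queue.Empty:
            return
        process(event)
        work_queue.task_done()
```

The in-memory set and queue keep the sketch self-contained. With several instances or restarts, you would likely want a shared store with key expiry and a durable queue instead.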

## URL Validation Fails

**Symptom**: You can’t enable the webhook endpoint in Marketplace because URL validation fails.

**Fix**:
- Handle the `endpoint.url_validation` event by responding with both `plainToken` (echoed from the request) and `encryptedToken` (the `plainToken` hashed with your webhook secret token).
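
A minimal sketch of the validation response, assuming the token arrives at `payload.plainToken` and `encryptedToken` is the HMAC-SHA256 hex digest of that token keyed with the webhook secret token. The function name `url_validation_response` is hypothetical.

```python
import hashlib
import hmac
import json
from typing import Optional


def url_validation_response(raw_body: bytes, secret_token: str) -> Optional[dict]:
    """Hypothetical helper: build the JSON reply, or return None for other events."""
    event = json.loads(raw_body)
    if event.get("event") != "endpoint.url_validation":
        return None  # let normal event handling take over

    # Assumption: the challenge token is nested under payload.plainToken.
    plain_token = event["payload"]["plainToken"]

    # Assumption: encryptedToken is a bare hex digest, with no "v0=" prefix.
    encrypted_token = hmac.new(
        secret_token.encode(), plain_token.encode(), hashlib.sha256
    ).hexdigest()

    return {"plainToken": plain_token, "encryptedToken": encrypted_token}
```

Return the dictionary as the JSON body of a 200 response directly from the request handler; the challenge cannot be answered from a background queue.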

See: [verification.md](../references/verification.md)

