# WebSockets 5-Minute Preflight Runbook

Use this before deep debugging. It catches common Zoom WebSockets failures quickly.

## Skill Doc Standard Note

- The standard agent-skill entrypoint is `SKILL.md`.
- This runbook is a recommended operational convention, not a required skill file.
- In larger skill docs, `SKILL.md` also serves as the navigation entrypoint.

## 1) Confirm OAuth Token Generation

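- Use the Server-to-Server (S2S) OAuth client ID, client secret, and account ID.
- Token endpoint: `https://zoom.us/oauth/token`.
- Request a new access token before the current one expires (the `account_credentials` grant does not issue a refresh token).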
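
A minimal sketch of the "renew before expiry" check, assuming you cache the issue time and lifetime with the token. The helper name `needs_new_token`, the 300-second margin, and the 3600-second sample lifetime are illustrative assumptions; use the lifetime your token response reports.

```bash
# Hypothetical helper: returns 0 when the cached token should be replaced.
# Args: issued_at (epoch seconds), lifetime (seconds), now (epoch seconds)
needs_new_token() {
  margin=300  # Assumption: renew 5 minutes early to absorb clock skew and latency
  [ "$3" -ge $(( $1 + $2 - margin )) ]
}

issued_at=$(date +%s)
# 3600 is a sample lifetime, not a guaranteed value
if needs_new_token "$issued_at" 3600 "$(date +%s)"; then
  echo "request a new token"
else
  echo "reuse cached token"
fi
```
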

### Token Sanity Checks

- Verify that the token response is JSON and contains `access_token`.
- Record the token's expiry time and renew it proactively.
- If auth fails intermittently, check for clock skew and stale cached tokens.
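
One way to script the first two checks, assuming the response reports its lifetime in an `expires_in` field. The helper `check_token_response` and the sample body are hypothetical, and the check uses `sed` pattern matching as a quick probe rather than a real JSON parser.

```bash
# Hypothetical helper: rough sanity check of a token response body.
check_token_response() {
  body=$(printf '%s' "$1" | tr -d '\n')
  # Crude shape test: catches HTML error pages and empty bodies
  case "$body" in
    '{'*'}') ;;
    *) echo "FAIL: not a JSON object"; return 1 ;;
  esac
  token=$(printf '%s' "$body" | sed -n 's/.*"access_token" *: *"\([^"]*\)".*/\1/p')
  # Assumption: the lifetime field is named expires_in and holds seconds
  expires=$(printf '%s' "$body" | sed -n 's/.*"expires_in" *: *\([0-9][0-9]*\).*/\1/p')
  if [ -z "$token" ]; then
    echo "FAIL: access_token missing"
    return 1
  fi
  # Report only the lifetime so the token never lands in logs
  echo "OK: expires_in=${expires:-unknown}"
}

check_token_response '{"access_token":"sample","expires_in":3600}'  # prints "OK: expires_in=3600"
```
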

## 2) Confirm Subscription Configuration

- Confirm the event subscription uses the WebSockets delivery type.
- Confirm every event type your app needs is selected and saved.
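
A small sketch for comparing the events your code expects against the events selected on the subscription, assuming you copy both lists by hand. The helper `missing_events` is hypothetical and the event names are only examples.

```bash
# Hypothetical helper: prints each required event that is not subscribed.
# Args: space-separated required events, space-separated subscribed events
missing_events() {
  for event in $1; do   # unquoted on purpose to split on spaces
    case " $2 " in
      *" $event "*) ;;   # exact name found in the subscribed list
      *) echo "$event" ;;
    esac
  done
}

# Example event names; substitute your own lists
missing_events "meeting.started meeting.ended" "meeting.started"  # prints "meeting.ended"
```
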

## 3) Confirm Connection URL and Auth

- Use the exact WebSocket URL shown in the Zoom subscription config.
- Attach a current access token in the location Zoom's WebSockets docs specify.
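
A minimal sketch of building the connection URL, assuming the token is passed as an `access_token` query parameter and is already URL-safe; confirm both against the current Zoom docs. The helper `build_ws_url`, the host, and the `subscriptionId` value are placeholders.

```bash
# Hypothetical helper: appends the token to the URL from the subscription config.
# Args: WebSocket URL, access token
build_ws_url() {
  case "$1" in
    wss://*) ;;
    *) echo "refusing non-wss URL" >&2; return 1 ;;
  esac
  # Use & if the URL already has a query string, otherwise ?
  case "$1" in
    *\?*) sep='&' ;;
    *) sep='?' ;;
  esac
  # Assumption: parameter name is access_token and the token needs no URL encoding
  printf '%s%saccess_token=%s\n' "$1" "$sep" "$2"
}

# Placeholder URL and token
build_ws_url "wss://example.invalid/ws?subscriptionId=abc" "sample-token"
```

Because the resulting URL contains a credential, keep it out of logs and rebuild it with a fresh token on each reconnect.
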

## 4) Confirm Runtime Reliability

- Reconnect automatically, with backoff between attempts.
- Handle heartbeat/ping-pong messages and connection lifecycle events (open, close, error).
- If multiple workers run, prevent more than one from consuming the same stream.
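
The heartbeat handling can be sketched as a timer decision, assuming the client tracks when it last sent a heartbeat and last received any message. The helper `heartbeat_action`, the 30-second interval, and the 90-second timeout are assumptions; take the real interval and message format from the Zoom docs.

```bash
# Hypothetical helper: prints the next action for a periodic liveness tick.
# Args: now, last heartbeat sent, last message received (all epoch seconds)
heartbeat_action() {
  interval=30  # Assumption: seconds between heartbeats
  timeout=90   # Assumption: silence after which the socket is treated as dead
  if [ $(( $1 - $3 )) -ge "$timeout" ]; then
    echo "reconnect"
  elif [ $(( $1 - $2 )) -ge "$interval" ]; then
    echo "send-heartbeat"
  else
    echo "wait"
  fi
}

heartbeat_action 1000 960 980  # prints "send-heartbeat"
```

Checking for silence first matters because a half-open socket can keep accepting writes long after the peer is gone.
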

### Minimal Reliability Policy

- Use exponential backoff with jitter so clients do not reconnect in lockstep.
- Cap retries and alert after sustained failures.
- Run only one active consumer per subscription stream in each environment.
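
A minimal sketch of this policy using full jitter and a `mkdir` lock, assuming your consumer command exits non-zero when the connection drops. The helpers `backoff_delay` and `run_consumer`, the 60-second cap, and the lock path are hypothetical.

```bash
# Hypothetical helper: full jitter, a random delay in [0, min(60, 2^attempt)] seconds.
backoff_delay() {
  ceiling=$(( 1 << $1 ))
  if [ "$ceiling" -gt 60 ]; then ceiling=60; fi  # Assumption: 60-second cap
  echo $(( RANDOM % (ceiling + 1) ))
}

# Hypothetical helper. Args: lock directory, max failures, consumer command...
run_consumer() {
  lock_dir=$1; max_failures=$2; shift 2
  # mkdir is atomic, so only one process on this host can hold the lock
  if ! mkdir "$lock_dir" 2>/dev/null; then
    echo "another consumer is active" >&2
    return 2
  fi
  failures=0
  until "$@"; do
    failures=$(( failures + 1 ))
    if [ "$failures" -ge "$max_failures" ]; then
      echo "ALERT: giving up after $failures failures" >&2
      rmdir "$lock_dir"
      return 1
    fi
    sleep "$(backoff_delay "$failures")"
  done
  rmdir "$lock_dir"
}

# `true` stands in for the real consumer command
run_consumer "${TMPDIR:-/tmp}/zoom-ws-demo.lock" 5 true && echo "clean exit"
```

This lock only covers one host and stays behind if the process is killed; multi-host deployments need a shared lock or leader election. A production loop would also reset the failure count after a healthy session.
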

## 5) Confirm Event Processing Semantics

- Do not assume events arrive in the order they occurred; compare timestamps when order matters.
- Make event handlers idempotent so a repeated delivery has no extra effect.
- Log event IDs and delivery timestamps.
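
A minimal dedupe sketch, assuming each event yields a stable unique ID (or a key you derive from its payload). The helper `handle_event`, the temp-file store, and the sample IDs are hypothetical.

```bash
# Assumption: a temp file stands in for a durable dedupe store
seen_file=$(mktemp)

# Hypothetical helper. Args: event ID, delivery timestamp
handle_event() {
  # -x matches the whole line, -F treats the ID as a literal string
  if grep -qxF -- "$1" "$seen_file"; then
    echo "skip id=$1 delivered_at=$2"
    return 0
  fi
  echo "process id=$1 delivered_at=$2"  # real work would happen here
  printf '%s\n' "$1" >> "$seen_file"    # record the ID only after the work
}

handle_event evt-1 1700000000  # prints "process id=evt-1 delivered_at=1700000000"
handle_event evt-1 1700000005  # prints "skip id=evt-1 delivered_at=1700000005"
```

Recording the ID after the work means a crash in between causes a repeat rather than a lost event, so the work itself should still be safe to run twice.
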

## 6) Quick Probes

- Access token request succeeds and returns JSON.
- WebSocket connects and receives at least one subscribed event.
- Reconnect path works after forced disconnect.

### Copy/Paste Validation Commands

```bash
# 1) Validate S2S token request
curl -X POST "https://zoom.us/oauth/token" \
  -H "Authorization: Basic $(printf '%s:%s' "$ZOOM_CLIENT_ID" "$ZOOM_CLIENT_SECRET" | base64)" \
  -H "Content-Type: application/x-www-form-urlencoded" \
  -d "grant_type=account_credentials&account_id=$ZOOM_ACCOUNT_ID"

# 2) Basic Zoom API probe with token
curl -X GET "https://api.zoom.us/v2/users/me" \
  -H "Authorization: Bearer $ZOOM_ACCESS_TOKEN"

# 3) Tail app logs while forcing reconnect tests
pm2 logs your-websocket-service --lines 120
```

Expected: the token and API probes return JSON, and the WebSocket service logs show a connect -> receive -> reconnect sequence.
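
One way to check that sequence automatically, assuming your service logs distinct markers for each step. The helper `check_sequence` and the three marker strings are hypothetical; swap in whatever your service actually logs.

```bash
# Hypothetical helper: reads log lines on stdin and checks the step order.
# Assumption: the three marker strings below match your service's log output.
check_sequence() {
  awk '
    step == 0 && /ws connected/      { step = 1; next }
    step == 1 && /ws event received/ { step = 2; next }
    step == 2 && /ws reconnected/    { step = 3 }
    END { print (step == 3 ? "PASS" : "FAIL") }
  '
}

# Sample input made of the assumed markers
printf '%s\n' "ws connected" "ws event received" "ws reconnected" | check_sequence  # prints "PASS"
```

Feed it a finite log (a saved file, or `pm2 logs` with `--nostream`), since the result prints only at end of input.
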

## 7) Fast Decision Tree

- **Connection refused/closed** -> invalid or expired token, wrong URL, or misconfigured subscription.
- **Connected but no events** -> wrong event types selected, or no account activity that triggers them.
- **Event storms/duplicates** -> missing dedupe/idempotency logic.
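
The same tree can be sketched as a script, assuming you can pull a connection status, a handled-event count, and a unique-ID count from your logs. The helper `triage` and its inputs are hypothetical.

```bash
# Hypothetical helper. Args: connected (yes/no), events handled, unique event IDs
triage() {
  if [ "$1" != "yes" ]; then
    echo "check token, URL, and subscription config"
  elif [ "$2" -eq 0 ]; then
    echo "check event selection and triggering activity"
  elif [ "$2" -gt "$3" ]; then
    # More handled events than unique IDs means something ran twice
    echo "check dedupe/idempotency logic"
  else
    echo "no known failure pattern"
  fi
}

triage yes 12 9  # prints "check dedupe/idempotency logic"
```
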

## 8) WebSockets vs Webhooks Guardrail

- If your use case does not need persistent, low-latency delivery, webhooks may be simpler to operate.
- Choose WebSockets when you can own connection lifecycle monitoring and reconnect behavior.
