---
name: setup-zoom-websockets
description: Reference skill for Zoom WebSockets. Use after routing to a low-latency event workflow when persistent connections, faster event delivery, or security constraints make WebSockets preferable to webhooks.
triggers:
  - "zoom websockets"
  - "websocket event subscription"
  - "persistent zoom events"
  - "low latency zoom events"
  - "zoom websocket connection"
---

# /setup-zoom-websockets

Background reference for persistent Zoom event streams. Prefer workflow routing first, then use this file when WebSockets are plausibly better than webhooks.

## WebSockets vs Webhooks

| Aspect | WebSockets | Webhooks |
|--------|------------|----------|
| **Connection** | Persistent, bidirectional | One-time HTTP POST |
| **Latency** | Lower (no HTTP overhead) | Higher (new connection per event) |
| **Security** | Direct connection, no exposed endpoint | Requires endpoint validation, IP whitelisting |
| **Model** | Pull (you connect to Zoom) | Push (Zoom connects to you) |
| **State** | Stateful (maintains connection) | Stateless (each event independent) |
| **Setup** | More complex (access token, connection) | Simpler (just endpoint URL) |

**Choose WebSockets when:**
- Real-time, low-latency updates are critical
- Security is paramount (banking, healthcare, finance)
- You don't want to expose a public endpoint
- You need bidirectional communication

**Choose Webhooks when:**
- You prefer a simpler setup
- You expect only a small number of event notifications
- You already run HTTP infrastructure that can receive events

## Prerequisites

- Server-to-Server OAuth app in [Zoom Marketplace](https://marketplace.zoom.us/)
- Account ID, Client ID, and Client Secret
- WebSocket subscription with events enabled

> **Need help with S2S OAuth?** See the **[zoom-oauth](../oauth/SKILL.md)** skill for complete authentication flows.

> **Start troubleshooting fast:** Use the **[5-Minute Runbook](RUNBOOK.md)** before deep debugging.

## Quick Start

### 1. Create Server-to-Server OAuth App

1. Go to [Zoom Marketplace](https://marketplace.zoom.us/develop/create)
2. Create a **Server-to-Server OAuth** app
3. Copy Account ID, Client ID, Client Secret
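
A minimal sketch of loading those three values and failing early when one is missing. The `ZOOM_*` variable names and the `loadCredentials` helper are assumptions for illustration; match them to the keys in your own `.env` file.

```javascript
// Assumption: these variable names are illustrative; align them with your .env keys.
const REQUIRED_KEYS = ['ZOOM_ACCOUNT_ID', 'ZOOM_CLIENT_ID', 'ZOOM_CLIENT_SECRET'];

// Hypothetical helper: checks the credentials and builds the Basic auth header value.
function loadCredentials(env = process.env) {
  const missing = REQUIRED_KEYS.filter((key) => !env[key]);
  if (missing.length > 0) {
    throw new Error(`Missing environment variables: ${missing.join(', ')}`);
  }

  // The token endpoint takes base64("client_id:client_secret")
  const pair = `${env.ZOOM_CLIENT_ID}:${env.ZOOM_CLIENT_SECRET}`;
  return {
    accountId: env.ZOOM_ACCOUNT_ID,
    basicAuth: `Basic ${Buffer.from(pair).toString('base64')}`
  };
}

// Placeholder values stand in for real credentials
const credentials = loadCredentials({
  ZOOM_ACCOUNT_ID: 'acct',
  ZOOM_CLIENT_ID: 'id',
  ZOOM_CLIENT_SECRET: 'secret'
});
console.log(credentials.basicAuth); // Basic aWQ6c2VjcmV0
```

Checking at startup turns a missing value into a clear error instead of a failed token request later.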

### 2. Enable WebSocket Subscription

1. In your app, go to **Feature** → **Event Subscriptions**
2. Add an Event Subscription
3. Select **WebSockets** as the method type
4. Select events to subscribe to (e.g., `meeting.created`, `meeting.started`)
5. Save the subscription; Zoom generates the WebSocket endpoint URL you will connect to
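
The generated endpoint still needs an access token before you can connect. A minimal sketch, assuming the endpoint has the `wss://ws.zoom.us/ws?subscriptionId=...` shape used in step 3; the helper names, subscription ID, and token are placeholders.

```javascript
// Hypothetical helper: adds the access token to the endpoint URL, encoding it as needed.
function buildWsUrl(endpointUrl, accessToken) {
  const url = new URL(endpointUrl);
  url.searchParams.set('access_token', accessToken);
  return url.toString();
}

// Hypothetical helper: masks the token so the URL is safe to log.
function redactToken(wsUrl) {
  const url = new URL(wsUrl);
  url.searchParams.set('access_token', 'REDACTED');
  return url.toString();
}

// Assumption: endpoint shape; copy the real value from your subscription settings.
const endpoint = 'wss://ws.zoom.us/ws?subscriptionId=sub123';
const wsUrl = buildWsUrl(endpoint, 'abc.def');

console.log(redactToken(wsUrl));
// wss://ws.zoom.us/ws?subscriptionId=sub123&access_token=REDACTED
```

Because the token travels in the query string, log only the redacted form.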

### 3. Connect via WebSocket

```javascript
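const WebSocket = require('ws');
const axios = require('axios');

// Assumption: variable names are illustrative; see references/environment-variables.md
const ACCOUNT_ID = process.env.ZOOM_ACCOUNT_ID;
const CLIENT_ID = process.env.ZOOM_CLIENT_ID;
const CLIENT_SECRET = process.env.ZOOM_CLIENT_SECRET;
const SUBSCRIPTION_ID = process.env.ZOOM_SUBSCRIPTION_ID;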

// Step 1: Get access token
async function getAccessToken() {
  const credentials = Buffer.from(`${CLIENT_ID}:${CLIENT_SECRET}`).toString('base64');
  
  const response = await axios.post(
    'https://zoom.us/oauth/token',
    new URLSearchParams({
      grant_type: 'account_credentials',
      account_id: ACCOUNT_ID
    }),
    {
      headers: {
        'Authorization': `Basic ${credentials}`,
        'Content-Type': 'application/x-www-form-urlencoded'
      }
    }
  );
  
  return response.data.access_token;
}

// Step 2: Connect to WebSocket
async function connectWebSocket() {
  const accessToken = await getAccessToken();
  
  // WebSocket URL from your subscription settings
  const wsUrl = `wss://ws.zoom.us/ws?subscriptionId=${SUBSCRIPTION_ID}&access_token=${accessToken}`;
  
  const ws = new WebSocket(wsUrl);
  
  ws.on('open', () => {
    console.log('WebSocket connection established');
  });
  
  ws.on('message', (data) => {
    const event = JSON.parse(data);
    console.log('Event received:', event.event);
    
    // Handle different event types
    switch (event.event) {
      case 'meeting.started':
        console.log(`Meeting started: ${event.payload.object.topic}`);
        break;
      case 'meeting.ended':
        console.log(`Meeting ended: ${event.payload.object.uuid}`);
        break;
      case 'meeting.participant_joined':
        console.log(`Participant joined: ${event.payload.object.participant.user_name}`);
        break;
    }
  });
  
  ws.on('close', (code, reason) => {
    console.log(`Connection closed: ${code} - ${reason}`);
    // Implement reconnection logic
  });
  
  ws.on('error', (error) => {
    console.error('WebSocket error:', error);
  });
  
  return ws;
}

connectWebSocket();
```
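
`getAccessToken()` requests a new token on every call. A minimal caching sketch, assuming the token response carries the standard OAuth `access_token` and `expires_in` (seconds) fields; `createTokenCache`, `fetchToken`, and the 60-second safety margin are illustrative choices.

```javascript
// Hypothetical helper: reuses a token until shortly before it expires.
// fetchToken must resolve to { access_token, expires_in } (expires_in in seconds).
function createTokenCache(fetchToken, { skewMs = 60000, now = Date.now } = {}) {
  let token = null;
  let expiresAt = 0;

  return async function getToken() {
    // Refresh skewMs early so a token does not expire mid-handshake
    if (token && now() < expiresAt - skewMs) {
      return token;
    }

    const response = await fetchToken();
    token = response.access_token;
    expiresAt = now() + response.expires_in * 1000;
    return token;
  };
}
```

To use it, have the token request return `response.data` rather than only `access_token`, and pass that function in as `fetchToken`.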

## Event Format

Events received via WebSocket have the same format as webhook events:

```json
{
  "event": "meeting.started",
  "event_ts": 1706123456789,
  "payload": {
    "account_id": "abcD3ojkdbjfg",
    "object": {
      "id": 1234567890,
      "uuid": "abcdefgh-1234-5678-abcd-1234567890ab",
      "host_id": "xyz789",
      "topic": "Team Standup",
      "type": 2,
      "start_time": "2024-01-25T10:00:00Z",
      "timezone": "America/Los_Angeles"
    }
  }
}
```
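
It helps to validate the shape of a message before handling it. A defensive parsing sketch: `parseEvent` is a hypothetical helper.

```javascript
// Hypothetical helper: returns a normalized event, or null for anything else.
function parseEvent(data) {
  let message;
  try {
    message = JSON.parse(data.toString());
  } catch {
    return null; // Not valid JSON
  }

  if (typeof message?.event !== 'string' || !message.payload) {
    return null; // Valid JSON, but not an event
  }

  return {
    type: message.event,
    receivedAt: new Date(message.event_ts), // event_ts is in milliseconds
    accountId: message.payload.account_id,
    object: message.payload.object
  };
}

const frame = Buffer.from(JSON.stringify({
  event: 'meeting.started',
  event_ts: 1706123456789,
  payload: { account_id: 'abcD3ojkdbjfg', object: { topic: 'Team Standup' } }
}));
const parsed = parseEvent(frame);
console.log(parsed.type, parsed.object.topic); // meeting.started Team Standup
```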

## Common Events

| Event | Description |
|-------|-------------|
| `meeting.created` | Meeting scheduled |
| `meeting.updated` | Meeting settings changed |
| `meeting.deleted` | Meeting deleted |
| `meeting.started` | Meeting begins |
| `meeting.ended` | Meeting ends |
| `meeting.participant_joined` | Participant joins meeting |
| `meeting.participant_left` | Participant leaves meeting |
| `recording.completed` | Cloud recording ready |
| `user.created` | New user added |
| `user.updated` | User details changed |
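
Event names follow a `family.action` pattern, which suits a lookup table once a `switch` grows long. A minimal sketch: `createDispatcher` is a hypothetical helper, and the `meeting.*` wildcard is a local convention of this sketch, not a Zoom subscription feature.

```javascript
// Hypothetical helper: tries the exact event name, then "<family>.*", then the fallback.
function createDispatcher(handlers, fallback = () => null) {
  const table = new Map(Object.entries(handlers));

  return function dispatch(event) {
    const family = event.event.split('.')[0];
    const handler = table.get(event.event) ?? table.get(`${family}.*`) ?? fallback;
    return handler(event.payload.object, event);
  };
}

const dispatch = createDispatcher({
  'meeting.started': (meeting) => `Meeting started: ${meeting.topic}`,
  // Assumption: "meeting.*" is interpreted only by this dispatcher
  'meeting.*': (meeting, event) => `Other meeting event: ${event.event}`
});

console.log(dispatch({
  event: 'meeting.started',
  payload: { object: { topic: 'Team Standup' } }
})); // Meeting started: Team Standup
```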

## Connection Management

### Keep-Alive

WebSocket connections require periodic heartbeats. Zoom will close idle connections.

```javascript
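const WebSocket = require('ws');

// Illustrative helper: ping every 30 seconds and stop once the socket closes
function startKeepAlive(ws) {
  const timer = setInterval(() => {
    if (ws.readyState === WebSocket.OPEN) {
      ws.ping();
    }
  }, 30000);
  ws.on('close', () => clearInterval(timer));
}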
```
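
Sending pings alone does not detect a connection that has silently died. A minimal ping/pong watchdog sketch for the `ws` client, assuming the server answers protocol-level pings with pongs; `watchLiveness` is a hypothetical helper meant to replace the plain ping loop.

```javascript
// Hypothetical helper: call it after the socket's 'open' event.
// Assumption: the server replies to each protocol-level ping with a pong.
function watchLiveness(ws, intervalMs = 30000) {
  let alive = true;

  ws.on('pong', () => {
    alive = true;
  });

  const timer = setInterval(() => {
    if (!alive) {
      // No pong since the previous ping: drop the socket, which emits 'close'
      ws.terminate();
      return;
    }
    alive = false;
    ws.ping();
  }, intervalMs);

  ws.on('close', () => clearInterval(timer));
}
```

Forcing the `close` event lets reconnection logic take over.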

### Reconnection

Reconnect automatically when the socket closes. Each attempt calls `connectWebSocket()` from the Quick Start, which requests a fresh access token:

```javascript
function connectWithReconnect() {
  const ws = connectWebSocket();
  
  ws.on('close', () => {
    console.log('Connection lost. Reconnecting in 5 seconds...');
    setTimeout(connectWithReconnect, 5000);
  });
  
  return ws;
}
```
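
A fixed 5-second delay retries at the same rate through a long outage. One alternative is exponential backoff with full jitter, sketched here; the helper names and the 1-second base and 60-second cap are illustrative assumptions, not Zoom requirements.

```javascript
// Hypothetical helper: random delay in [0, min(maxMs, baseMs * 2^attempt)).
// Assumption: baseMs and maxMs defaults are illustrative values.
function backoffDelay(attempt, { baseMs = 1000, maxMs = 60000, random = Math.random } = {}) {
  const ceiling = Math.min(maxMs, baseMs * 2 ** attempt);
  return Math.floor(random() * ceiling);
}

// Hypothetical helper: `connect` is an async function that resolves to a socket.
function keepConnected(connect, delayFor = backoffDelay, schedule = setTimeout) {
  let attempt = 0;
  const retry = () => schedule(start, delayFor(attempt++));

  async function start() {
    try {
      const ws = await connect();
      ws.once('open', () => {
        attempt = 0; // A successful handshake resets the backoff
      });
      ws.once('close', retry);
    } catch (error) {
      console.error('Connect failed:', error.message);
      retry();
    }
  }

  return start();
}
```

Call it as `keepConnected(connectWebSocket)`. The jitter spreads retries out so that many clients do not reconnect at the same instant.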

### Single Connection Limit

**Important:** Only ONE WebSocket connection can be open per subscription at a time. Opening a new connection will close the existing one.
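
Two callers that each reconnect on close can keep evicting each other. A minimal sketch of an in-process guard that shares one connection per subscription; `createConnectionManager` and its `connect(subscriptionId)` argument are hypothetical names.

```javascript
// Hypothetical helper: `connect(subscriptionId)` resolves to a socket.
function createConnectionManager(connect) {
  // Store promises so concurrent callers share a connection that is still being set up
  const active = new Map();

  return function getConnection(subscriptionId) {
    if (!active.has(subscriptionId)) {
      const pending = Promise.resolve()
        .then(() => connect(subscriptionId))
        .then(
          (ws) => {
            // Free the slot once this socket closes
            ws.once('close', () => active.delete(subscriptionId));
            return ws;
          },
          (error) => {
            // Free the slot so the next call can retry
            active.delete(subscriptionId);
            throw error;
          }
        );
      active.set(subscriptionId, pending);
    }
    return active.get(subscriptionId);
  };
}
```

This guard covers a single process only. With multiple instances, let one instance own the connection (for example, through a shared lock) or give each instance its own subscription.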

## Detailed References

- **[references/connection.md](references/connection.md)** - Connection lifecycle, authentication, error handling
- **[references/events.md](references/events.md)** - Complete event types reference

## Troubleshooting

- **[troubleshooting/common-issues.md](troubleshooting/common-issues.md)** - Subscription URL confusion, disconnects, no-events debugging

## Sample Repositories

### Official / Community

| Type | Repository | Description |
|------|------------|-------------|
| Node.js | [just-zoomit/zoom-websockets](https://github.com/just-zoomit/zoom-websockets) | WebSocket sample with S2S OAuth |

## WebSockets vs RTMS

Don't confuse WebSocket event subscriptions with RTMS (Realtime Media Streams):

| Feature | WebSockets | RTMS |
|---------|------------|------|
| **Purpose** | Event notifications | Media streams |
| **Data** | Meeting events, user events | Audio, video, transcripts |
| **Use case** | React to Zoom events | AI/ML, live transcription |
| **Skill** | This skill | **rtms** |

For real-time audio/video/transcript data, use the **rtms** skill instead.

## Resources

- **WebSockets docs**: https://developers.zoom.us/docs/api/websockets/
- **Webhooks comparison**: https://www.zoom.com/en/blog/a-guide-to-webhooks-and-websockets/
- **Developer forum**: https://devforum.zoom.us/

## Environment Variables

- See [references/environment-variables.md](references/environment-variables.md) for standardized `.env` keys and where to find each value.
