# WebSockets - Connection Management

Detailed guide for managing WebSocket connections to Zoom.

## Connection Lifecycle

```
1. Generate access token (S2S OAuth)
         ↓
2. Open WebSocket connection with token
         ↓
3. Receive events in real-time
         ↓
4. Handle disconnects and reconnect
         ↓
5. Close connection when done
```

## Authentication

WebSocket connections require a valid Server-to-Server OAuth access token.

### Generate Access Token

```javascript
const axios = require('axios');

/**
 * Requests an access token from Zoom using the `account_credentials` grant.
 *
 * @param {string} accountId - Sent as `account_id` in the form body.
 * @param {string} clientId - Username part of the Basic auth header.
 * @param {string} clientSecret - Password part of the Basic auth header.
 * @returns {Promise<{accessToken: string, expiresIn: number}>} The token and its lifetime.
 */
async function getAccessToken(accountId, clientId, clientSecret) {
  const basicAuth = Buffer.from(`${clientId}:${clientSecret}`).toString('base64');

  const form = new URLSearchParams();
  form.set('grant_type', 'account_credentials');
  form.set('account_id', accountId);

  const headers = {
    'Authorization': `Basic ${basicAuth}`,
    'Content-Type': 'application/x-www-form-urlencoded'
  };

  const { data } = await axios.post('https://zoom.us/oauth/token', form, { headers });

  // expires_in is usually 3600 seconds (1 hour)
  const { access_token: accessToken, expires_in: expiresIn } = data;
  return { accessToken, expiresIn };
}
```

### Token Refresh

Access tokens expire after 1 hour. Implement token refresh before expiration:

```javascript
/**
 * Minimal client that refreshes its access token shortly before expiry and
 * reopens the socket with the new token.
 */
class ZoomWebSocketClient {
  /**
   * @param {string} accountId - Passed to getAccessToken().
   * @param {string} clientId - Passed to getAccessToken().
   * @param {string} clientSecret - Passed to getAccessToken().
   * @param {string} subscriptionId - Used in the connection URL.
   */
  constructor(accountId, clientId, clientSecret, subscriptionId) {
    this.accountId = accountId;
    this.clientId = clientId;
    this.clientSecret = clientSecret;
    this.subscriptionId = subscriptionId;
    this.ws = null;
    this.accessToken = null;
    this.tokenExpiry = null;
  }
  
  /**
   * Fetches a new token if there is none or the current one is about to expire.
   * Does not touch the socket.
   *
   * @returns {Promise<boolean>} True if a new token was fetched.
   */
  async ensureFreshToken() {
    const now = Date.now();
    const bufferTime = 5 * 60 * 1000; // 5 minutes before expiry
    
    if (this.tokenExpiry && now < this.tokenExpiry - bufferTime) {
      return false;
    }
    
    const { accessToken, expiresIn } = await getAccessToken(
      this.accountId, this.clientId, this.clientSecret
    );
    this.accessToken = accessToken;
    this.tokenExpiry = now + (expiresIn * 1000);
    return true;
  }
  
  /** Refreshes the token if needed and, if a socket exists, reopens it with the new token. */
  async refreshTokenIfNeeded() {
    const refreshed = await this.ensureFreshToken();
    
    // Reconnect with new token
    if (refreshed && this.ws) {
      this.openSocket();
    }
  }
  
  /** Ensures the token is fresh, then opens exactly one socket. */
  async connect() {
    // Not refreshTokenIfNeeded(): that may open a socket itself, leaving two.
    await this.ensureFreshToken();
    this.openSocket();
  }
  
  /** Closes the previous socket (if any) and opens a new one with the current token. */
  openSocket() {
    this.ws?.close();
    
    const wsUrl = `wss://ws.zoom.us/ws?subscriptionId=${this.subscriptionId}&access_token=${this.accessToken}`;
    this.ws = new WebSocket(wsUrl);
    
    // Set up event handlers...
  }
}
```

## Connection URL

```
wss://ws.zoom.us/ws?subscriptionId={SUBSCRIPTION_ID}&access_token={ACCESS_TOKEN}
```

| Parameter | Description |
|-----------|-------------|
| `subscriptionId` | Your WebSocket subscription ID from Marketplace |
| `access_token` | Valid S2S OAuth access token |

## Connection Limits

| Limit | Value |
|-------|-------|
| **Connections per subscription** | 1 (opening a new connection closes the existing one) |
| **Connection timeout** | Varies (implement keep-alive) |
| **Message size** | Check Zoom docs for current limits |

## Keep-Alive / Heartbeat

Keep the connection alive by sending periodic pings:

```javascript
/**
 * Opens a WebSocket and pings it every 30 seconds while it is open.
 */
class WebSocketManager {
  constructor() {
    this.ws = null;
    this.pingInterval = null;
  }
  
  /** Starts the ping timer, replacing any timer that is already running. */
  startHeartbeat() {
    // Overwriting pingInterval without clearing it would leak the old timer
    this.stopHeartbeat();
    
    // Ping every 30 seconds
    this.pingInterval = setInterval(() => {
      if (this.ws?.readyState === WebSocket.OPEN) {
        this.ws.ping();
        console.log('Ping sent');
      }
    }, 30000);
  }
  
  /** Stops the ping timer if one is running. */
  stopHeartbeat() {
    if (this.pingInterval) {
      clearInterval(this.pingInterval);
      this.pingInterval = null;
    }
  }
  
  /**
   * Opens a socket and ties the heartbeat to its open/close events.
   *
   * @param {string} url - WebSocket URL to connect to.
   */
  connect(url) {
    const ws = new WebSocket(url);
    this.ws = ws;
    
    ws.on('open', () => {
      console.log('Connected');
      this.startHeartbeat();
    });
    
    ws.on('pong', () => {
      console.log('Pong received - connection alive');
    });
    
    // An 'error' event with no listener is thrown by Node's EventEmitter
    ws.on('error', (error) => {
      console.error('WebSocket error:', error.message);
    });
    
    ws.on('close', () => {
      // A replaced socket must not stop the heartbeat of the current one
      if (this.ws === ws) {
        this.stopHeartbeat();
      }
    });
  }
}
```

## Reconnection Strategy

Implement exponential backoff for reconnection:

```javascript
/**
 * WebSocket wrapper that reconnects with exponential backoff until close()
 * is called or the attempt limit is reached.
 */
class ReconnectingWebSocket {
  /**
   * @param {object} config - Provides accountId, clientId, clientSecret and subscriptionId.
   */
  constructor(config) {
    this.config = config;
    this.ws = null;
    this.reconnectAttempts = 0;
    this.maxReconnectAttempts = 10;
    this.baseDelay = 1000; // 1 second
    this.maxDelay = 30000; // 30 seconds
    this.reconnectTimer = null;
    this.closed = false; // Set by close() to suppress reconnection
  }
  
  /** Fetches a token and opens the socket; failures schedule a retry instead of rejecting. */
  async connect() {
    this.closed = false;
    
    try {
      const token = await getAccessToken(
        this.config.accountId,
        this.config.clientId,
        this.config.clientSecret
      );
      
      // close() may have been called while the token request was in flight
      if (this.closed) {
        return;
      }
      
      const url = `wss://ws.zoom.us/ws?subscriptionId=${this.config.subscriptionId}&access_token=${token.accessToken}`;
      
      const ws = new WebSocket(url);
      this.ws = ws;
      
      ws.on('open', () => {
        console.log('Connected successfully');
        this.reconnectAttempts = 0; // Reset on successful connection
      });
      
      ws.on('close', (code, reason) => {
        console.log(`Disconnected: ${code} - ${reason}`);
        // Sockets released by close() or replaced by a newer one must not reconnect
        if (this.ws === ws) {
          this.scheduleReconnect();
        }
      });
      
      ws.on('error', (error) => {
        console.error('WebSocket error:', error.message);
      });
      
      ws.on('message', (data) => {
        let event;
        try {
          event = JSON.parse(data);
        } catch (error) {
          console.error('Ignoring malformed message:', error.message);
          return;
        }
        this.handleMessage(event);
      });
      
    } catch (error) {
      console.error('Connection failed:', error.message);
      if (!this.closed) {
        this.scheduleReconnect();
      }
    }
  }
  
  /** Schedules the next connect() attempt, or gives up once the limit is reached. */
  scheduleReconnect() {
    if (this.reconnectAttempts >= this.maxReconnectAttempts) {
      console.error('Max reconnection attempts reached');
      return;
    }
    
    // Exponential backoff with jitter
    const delay = Math.min(
      this.baseDelay * Math.pow(2, this.reconnectAttempts) + Math.random() * 1000,
      this.maxDelay
    );
    
    console.log(`Reconnecting in ${delay}ms (attempt ${this.reconnectAttempts + 1})`);
    
    // Keep at most one pending attempt
    clearTimeout(this.reconnectTimer);
    this.reconnectTimer = setTimeout(() => {
      this.reconnectTimer = null;
      this.reconnectAttempts++;
      this.connect();
    }, delay);
  }
  
  /**
   * Called with each parsed message.
   *
   * @param {object} event - Parsed JSON message.
   */
  handleMessage(event) {
    // Override this method to handle events
    console.log('Event:', event.event, event.payload);
  }
  
  /** Closes the socket and cancels any pending reconnection. */
  close() {
    this.closed = true;
    clearTimeout(this.reconnectTimer);
    this.reconnectTimer = null;
    
    const ws = this.ws;
    // Detach first so the 'close' handler treats this socket as released
    this.ws = null;
    ws?.close();
  }
}
```

## Error Handling

### Common Error Codes

| Code | Meaning | Action |
|------|---------|--------|
| 1000 | Normal closure | Clean shutdown |
| 1001 | Going away | Server shutting down, reconnect |
| 1006 | Abnormal closure | Network issue, reconnect |
| 1008 | Policy violation | Check token validity |
| 1011 | Internal error | Server error, retry later |

### Error Handling Example

```javascript
// Pick a recovery action from the close code
ws.on('close', (closeCode, closeReason) => {
  if (closeCode === 1000) {
    console.log('Connection closed normally');
    return;
  }

  if (closeCode === 1008) {
    console.log('Auth error - refreshing token');
    refreshTokenAndReconnect();
    return;
  }

  // Every remaining code reconnects; only the log message differs
  const isConnectionLoss = closeCode === 1001 || closeCode === 1006;
  if (isConnectionLoss) {
    console.log('Connection lost, reconnecting...');
  } else {
    console.log(`Unexpected close: ${closeCode} - ${closeReason}`);
  }
  scheduleReconnect();
});

// Log only: the 'close' event will follow, handle reconnection there
ws.on('error', (err) => {
  console.error('WebSocket error:', err);
});
```

## Complete Example

```javascript
const WebSocket = require('ws');
const axios = require('axios');

/**
 * Zoom WebSocket client with keep-alive pings, scheduled token refresh and
 * reconnection with exponential backoff.
 */
class ZoomWebSocketClient {
  /**
   * @param {object} config - Provides accountId, clientId, clientSecret and subscriptionId.
   */
  constructor(config) {
    this.config = config;
    this.ws = null;
    this.accessToken = null;
    this.tokenExpiry = null;
    this.pingInterval = null;
    this.refreshTimer = null;
    this.reconnectTimer = null;
    this.reconnectAttempts = 0;
    this.stopped = false; // Set by disconnect() to suppress automatic reconnection
    this.handlers = new Map();
  }
  
  /**
   * Registers the handler for an event name, replacing any previous one.
   *
   * @param {string} event - Matched against the message's `event` field.
   * @param {Function} handler - Called with the message's `payload` field.
   */
  on(event, handler) {
    this.handlers.set(event, handler);
  }
  
  /**
   * Fetches an access token and records it with its expiry time.
   *
   * @returns {Promise<string>} The access token.
   */
  async getAccessToken() {
    const credentials = Buffer.from(
      `${this.config.clientId}:${this.config.clientSecret}`
    ).toString('base64');
    
    const response = await axios.post(
      'https://zoom.us/oauth/token',
      new URLSearchParams({
        grant_type: 'account_credentials',
        account_id: this.config.accountId
      }),
      {
        headers: {
          'Authorization': `Basic ${credentials}`,
          'Content-Type': 'application/x-www-form-urlencoded'
        }
      }
    );
    
    this.accessToken = response.data.access_token;
    this.tokenExpiry = Date.now() + (response.data.expires_in * 1000);
    
    return this.accessToken;
  }
  
  /** Fetches a token and opens the socket. Rejects if the token request fails. */
  async connect() {
    this.stopped = false;
    await this.getAccessToken();
    
    // disconnect() may have been called while the token request was in flight
    if (!this.stopped) {
      this.openSocket();
    }
  }
  
  /** Closes the previous socket (if any) and opens a new one with the current token. */
  openSocket() {
    clearTimeout(this.reconnectTimer);
    this.ws?.close(1000);
    
    const url = `wss://ws.zoom.us/ws?subscriptionId=${this.config.subscriptionId}&access_token=${this.accessToken}`;
    
    const ws = new WebSocket(url);
    this.ws = ws;
    
    ws.on('open', () => {
      console.log('WebSocket connected');
      this.reconnectAttempts = 0;
      this.startPing();
      this.scheduleTokenRefresh();
    });
    
    ws.on('message', (data) => {
      let event;
      try {
        event = JSON.parse(data);
      } catch (error) {
        console.error('Ignoring malformed message:', error.message);
        return;
      }
      this.handlers.get(event.event)?.(event.payload);
    });
    
    ws.on('close', (code) => {
      console.log(`Disconnected: ${code}`);
      // A replaced socket must not stop the new socket's timers or reconnect
      if (this.ws !== ws) {
        return;
      }
      this.stopPing();
      clearTimeout(this.refreshTimer);
      if (code !== 1000 && !this.stopped) {
        this.reconnect();
      }
    });
    
    ws.on('error', (error) => {
      console.error('Error:', error.message);
    });
  }
  
  /** Pings the current socket every 30 seconds, replacing any running ping timer. */
  startPing() {
    this.stopPing();
    this.pingInterval = setInterval(() => {
      if (this.ws?.readyState === WebSocket.OPEN) {
        this.ws.ping();
      }
    }, 30000);
  }
  
  /** Stops the ping timer if one is running. */
  stopPing() {
    if (this.pingInterval) {
      clearInterval(this.pingInterval);
      this.pingInterval = null;
    }
  }
  
  /** Schedules a single token refresh, replacing any previously scheduled one. */
  scheduleTokenRefresh() {
    const refreshIn = this.tokenExpiry - Date.now() - 300000; // 5 min before expiry
    clearTimeout(this.refreshTimer);
    this.refreshTimer = setTimeout(() => {
      this.refreshToken().catch((error) => this.handleConnectFailure(error));
    }, refreshIn);
  }
  
  /** Fetches a new token and swaps the socket for one that uses it. */
  async refreshToken() {
    await this.getAccessToken();
    // Close and reconnect with new token
    if (!this.stopped) {
      this.openSocket();
    }
  }
  
  /** Schedules a connect() attempt with exponential backoff capped at 30 seconds. */
  reconnect() {
    const delay = Math.min(1000 * Math.pow(2, this.reconnectAttempts), 30000);
    this.reconnectAttempts++;
    console.log(`Reconnecting in ${delay}ms...`);
    clearTimeout(this.reconnectTimer);
    this.reconnectTimer = setTimeout(() => {
      this.connect().catch((error) => this.handleConnectFailure(error));
    }, delay);
  }
  
  /**
   * Logs a failed timer-driven connect/refresh and retries unless disconnected.
   *
   * @param {Error} error - The rejection reason.
   */
  handleConnectFailure(error) {
    console.error('Connection failed:', error.message);
    if (!this.stopped) {
      this.reconnect();
    }
  }
  
  /** Closes the socket and cancels all timers so the client stays disconnected. */
  disconnect() {
    this.stopped = true;
    this.stopPing();
    clearTimeout(this.refreshTimer);
    clearTimeout(this.reconnectTimer);
    this.ws?.close(1000);
  }
}

// Usage
// Credentials and the subscription ID are read from environment variables
const client = new ZoomWebSocketClient({
  accountId: process.env.ZOOM_ACCOUNT_ID,
  clientId: process.env.ZOOM_CLIENT_ID,
  clientSecret: process.env.ZOOM_CLIENT_SECRET,
  subscriptionId: process.env.ZOOM_SUBSCRIPTION_ID
});

// Register handlers before connecting so early events are not dropped
client.on('meeting.started', (payload) => {
  console.log(`Meeting started: ${payload.object.topic}`);
});

client.on('meeting.ended', (payload) => {
  console.log(`Meeting ended: ${payload.object.uuid}`);
});

client.on('meeting.participant_joined', (payload) => {
  console.log(`Participant joined: ${payload.object.participant.user_name}`);
});

// connect() rejects when the initial token request fails
client.connect().catch((error) => {
  console.error('Failed to connect:', error.message);
  process.exitCode = 1;
});
```

## Resources

- **WebSockets docs**: https://developers.zoom.us/docs/api/websockets/
- **S2S OAuth guide**: https://developers.zoom.us/docs/internal-apps/s2s-oauth/
