# Zoom WebSockets Environment Variables

## Standard `.env` keys

| Variable | Required | Used for | Where to find |
| --- | --- | --- | --- |
| `ZOOM_CLIENT_ID` | Yes | OAuth app identity for WebSocket subscriptions | Zoom Marketplace -> OAuth app -> App Credentials |
| `ZOOM_CLIENT_SECRET` | Yes | OAuth app secret | Zoom Marketplace -> OAuth app -> App Credentials |
| `ZOOM_ACCOUNT_ID` | Only for Server-to-Server (S2S) OAuth | Account-level token grant for service apps | Zoom Marketplace -> Server-to-Server OAuth app -> App Credentials |
| `ZOOM_SUBSCRIPTION_ID` | After setup | Persisted subscription identifier used to reconnect or resume | Response from the create-subscription API call |
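
The "Required" column can be enforced at startup so that a missing key fails early. This is a minimal sketch, assuming the `.env` values are already loaded into the process environment. The `load_zoom_config` helper, its `s2s` flag, and the returned dictionary keys are hypothetical names, not part of any Zoom SDK.

```python
import os
from typing import Dict, Mapping, Optional


def load_zoom_config(
    s2s: bool = False, env: Optional[Mapping[str, str]] = None
) -> Dict[str, Optional[str]]:
    """Hypothetical helper: read and validate the Zoom `.env` keys."""
    env = os.environ if env is None else env

    # The client ID and secret are always required.
    required = ["ZOOM_CLIENT_ID", "ZOOM_CLIENT_SECRET"]
    # The account ID is only required in Server-to-Server OAuth mode.
    if s2s:
        required.append("ZOOM_ACCOUNT_ID")

    # Treat unset and empty values the same way.
    missing = [key for key in required if not env.get(key)]
    if missing:
        raise ValueError("Missing environment variables: " + ", ".join(missing))

    return {
        "client_id": env["ZOOM_CLIENT_ID"],
        "client_secret": env["ZOOM_CLIENT_SECRET"],
        "account_id": env.get("ZOOM_ACCOUNT_ID") or None,
        # None until the first subscription has been created and stored.
        "subscription_id": env.get("ZOOM_SUBSCRIPTION_ID") or None,
    }
```

A service app would call `load_zoom_config(s2s=True)`. The error message lists only key names, so secret values do not end up in logs.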

## Runtime-only values

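- `ZOOM_ACCESS_TOKEN`: short-lived OAuth access token obtained at runtime from the app credentials; it expires, so request it when needed instead of storing it in `.env`.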
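
One way to handle a runtime-only token is to request it on demand and cache it in memory until shortly before it expires. This sketch assumes Server-to-Server OAuth with the `https://zoom.us/oauth/token` endpoint, the `account_credentials` grant type, HTTP Basic client authentication, and `access_token` / `expires_in` response fields; confirm these against the current Zoom documentation. The helper names and the 60-second refresh margin are hypothetical.

```python
import base64
import json
import time
import urllib.parse
import urllib.request
from typing import Any, Callable, Dict, Optional

# Assumption: Server-to-Server OAuth token endpoint.
TOKEN_URL = "https://zoom.us/oauth/token"


def build_token_request(
    client_id: str, client_secret: str, account_id: str
) -> urllib.request.Request:
    """Hypothetical helper: build (but do not send) the token request."""
    # Assumption: grant type and parameter names for the account-level grant.
    body = urllib.parse.urlencode(
        {"grant_type": "account_credentials", "account_id": account_id}
    ).encode()
    basic = base64.b64encode(f"{client_id}:{client_secret}".encode()).decode()
    headers = {
        "Authorization": f"Basic {basic}",
        "Content-Type": "application/x-www-form-urlencoded",
    }
    return urllib.request.Request(TOKEN_URL, data=body, headers=headers, method="POST")


def fetch_token(request: urllib.request.Request) -> Dict[str, Any]:
    """Hypothetical helper: send the request and decode the JSON response."""
    with urllib.request.urlopen(request, timeout=10) as response:
        return json.load(response)


class TokenCache:
    """Hypothetical in-memory holder for the access token."""

    def __init__(
        self,
        fetch: Callable[[], Dict[str, Any]],
        margin: float = 60.0,  # assumed safety margin, in seconds
        clock: Callable[[], float] = time.monotonic,
    ) -> None:
        self._fetch = fetch
        self._margin = margin
        self._clock = clock
        self._token: Optional[str] = None
        self._refresh_at = 0.0

    def get(self) -> str:
        # Fetch a new token on first use or once the margin has been reached.
        if self._token is None or self._clock() >= self._refresh_at:
            payload = self._fetch()
            # Assumption: response field names.
            self._token = payload["access_token"]
            self._refresh_at = self._clock() + payload["expires_in"] - self._margin
        return self._token
```

For example, `TokenCache(lambda: fetch_token(build_token_request(client_id, client_secret, account_id)))` returns the same token from `get()` until it nears expiry. Passing the fetch function in keeps the cache testable without network access.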

## Notes

- `ZOOM_SUBSCRIPTION_ID` does not come from the Marketplace UI; your app stores it after calling the subscription API and reuses it on later connections.
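
The store-and-reuse step can be sketched as a lookup that creates a subscription only when no identifier exists yet. This assumes a local JSON file as the store. The `get_subscription_id` helper, the file layout, and the `create_subscription` callback (a stand-in for your own call to the subscription API) are hypothetical.

```python
import json
import os
from pathlib import Path
from typing import Callable, Mapping, Optional


def get_subscription_id(
    state_file: Path,
    create_subscription: Callable[[], str],
    env: Optional[Mapping[str, str]] = None,
) -> str:
    """Hypothetical helper: reuse a stored subscription ID or create one."""
    env = os.environ if env is None else env

    # An explicitly configured value takes precedence over the stored one.
    configured = env.get("ZOOM_SUBSCRIPTION_ID")
    if configured:
        return configured

    # Assumption: the ID is persisted as {"subscription_id": "..."}.
    if state_file.exists():
        return json.loads(state_file.read_text())["subscription_id"]

    # First run: call the subscription API (hypothetical callback), then persist.
    subscription_id = create_subscription()
    state_file.write_text(json.dumps({"subscription_id": subscription_id}))
    return subscription_id
```

A single file suits one process. With several instances, a shared store such as a database would likely be a better fit, since each instance could otherwise create its own subscription.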
