# WebSockets - Event Types

Complete reference for events available via Zoom WebSockets.

## Event Structure

All WebSocket events share this structure (the per-event examples in this reference omit `event_ts` for brevity):

```jsonc
{
  "event": "event.type",
  "event_ts": 1706123456789,
  "payload": {
    "account_id": "abcD3ojkdbjfg",
    "object": {
      // Event-specific data
    }
  }
}
```

| Field | Type | Description |
|-------|------|-------------|
| `event` | string | Event type identifier |
| `event_ts` | number | Unix timestamp (milliseconds) |
| `payload.account_id` | string | Zoom account ID |
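| `payload.object` | object | Event-specific payload |
| `payload.old_object` | object | Previous values of changed fields (update events such as `meeting.updated` and `user.updated`) |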
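
A minimal sketch of checking a raw message against these fields before using it. The `parseEvent` helper and the shape it returns are hypothetical, and it assumes the message body is the event JSON itself rather than being nested in an outer wrapper.

```javascript
// Hypothetical helper: returns a normalized event, or null if the message does not match.
// Assumption: `raw` holds the event JSON directly, with no outer wrapper.
function parseEvent(raw) {
  let message;
  try {
    message = JSON.parse(raw);
  } catch {
    return null; // Not valid JSON
  }

  const object = message?.payload?.object;
  if (
    typeof message?.event !== 'string' ||
    typeof message.event_ts !== 'number' ||
    typeof object !== 'object' ||
    object === null
  ) {
    return null; // Required fields are missing or have the wrong type
  }

  return {
    type: message.event,
    occurredAt: new Date(message.event_ts), // Already in milliseconds, so no scaling
    accountId: message.payload.account_id,
    object
  };
}

const parsed = parseEvent(JSON.stringify({
  event: 'meeting.started',
  event_ts: 1706123456789,
  payload: { account_id: 'abcD3ojkdbjfg', object: { id: 1234567890 } }
}));
console.log(parsed.occurredAt.toISOString()); // 2024-01-24T19:10:56.789Z
```

Returning `null` instead of throwing keeps one unexpected message from crashing the listener.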

## Meeting Events

### meeting.created

Triggered when a meeting is scheduled.

```json
{
  "event": "meeting.created",
  "payload": {
    "account_id": "abcD3ojkdbjfg",
    "object": {
      "id": 1234567890,
      "uuid": "abcdefgh-1234-5678-abcd-1234567890ab",
      "host_id": "xyz789",
      "topic": "Weekly Team Sync",
      "type": 2,
      "start_time": "2024-01-25T10:00:00Z",
      "duration": 60,
      "timezone": "America/Los_Angeles"
    }
  }
}
```

### meeting.updated

Triggered when meeting settings are changed.

```json
{
  "event": "meeting.updated",
  "payload": {
    "account_id": "abcD3ojkdbjfg",
    "object": {
      "id": 1234567890,
      "topic": "Updated: Weekly Team Sync"
    },
    "old_object": {
      "topic": "Weekly Team Sync"
    }
  }
}
```
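
Comparing `old_object` with `object` shows what changed. This sketch uses a hypothetical `listChanges` helper and assumes every changed field appears as a key in `old_object`.

```javascript
// Hypothetical helper: list each field whose value differs between old_object and object.
// Assumption: every changed field appears as a key in old_object.
function listChanges(payload) {
  const previous = payload.old_object ?? {};
  return Object.keys(previous)
    // Compare serialized values so nested objects are matched by content (key order matters)
    .filter((field) => JSON.stringify(previous[field]) !== JSON.stringify(payload.object[field]))
    .map((field) => ({ field, from: previous[field], to: payload.object[field] }));
}

const changes = listChanges({
  object: { id: 1234567890, topic: 'Updated: Weekly Team Sync' },
  old_object: { topic: 'Weekly Team Sync' }
});
console.log(changes);
```

The same approach should apply to `user.updated`, which uses the same pair of fields.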

### meeting.deleted

Triggered when a meeting is deleted.

```json
{
  "event": "meeting.deleted",
  "payload": {
    "account_id": "abcD3ojkdbjfg",
    "object": {
      "id": 1234567890,
      "uuid": "abcdefgh-1234-5678-abcd-1234567890ab",
      "host_id": "xyz789"
    }
  }
}
```

### meeting.started

Triggered when a meeting begins.

```json
{
  "event": "meeting.started",
  "payload": {
    "account_id": "abcD3ojkdbjfg",
    "object": {
      "id": 1234567890,
      "uuid": "abcdefgh-1234-5678-abcd-1234567890ab",
      "host_id": "xyz789",
      "topic": "Weekly Team Sync",
      "type": 2,
      "start_time": "2024-01-25T10:00:00Z",
      "timezone": "America/Los_Angeles"
    }
  }
}
```

### meeting.ended

Triggered when a meeting ends.

```json
{
  "event": "meeting.ended",
  "payload": {
    "account_id": "abcD3ojkdbjfg",
    "object": {
      "id": 1234567890,
      "uuid": "abcdefgh-1234-5678-abcd-1234567890ab",
      "host_id": "xyz789",
      "topic": "Weekly Team Sync",
      "start_time": "2024-01-25T10:00:00Z",
      "end_time": "2024-01-25T11:05:00Z",
      "duration": 65
    }
  }
}
```
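
The elapsed time can be derived from `start_time` and `end_time` instead of read from `duration`. A minimal sketch, assuming both timestamps are ISO 8601 strings as in the sample payload (`elapsedMinutes` is a hypothetical name):

```javascript
// Hypothetical helper: whole minutes between start_time and end_time.
// Assumption: both fields are present and in ISO 8601 format.
function elapsedMinutes(meeting) {
  const elapsedMs = Date.parse(meeting.end_time) - Date.parse(meeting.start_time);
  return Math.round(elapsedMs / 60000); // 60,000 ms per minute
}

const minutes = elapsedMinutes({
  start_time: '2024-01-25T10:00:00Z',
  end_time: '2024-01-25T11:05:00Z'
});
console.log(minutes); // 65
```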

### meeting.participant_joined

Triggered when a participant joins the meeting.

```json
{
  "event": "meeting.participant_joined",
  "payload": {
    "account_id": "abcD3ojkdbjfg",
    "object": {
      "id": 1234567890,
      "uuid": "abcdefgh-1234-5678-abcd-1234567890ab",
      "host_id": "xyz789",
      "participant": {
        "id": "participant123",
        "user_id": "user456",
        "user_name": "John Doe",
        "email": "john@example.com",
        "join_time": "2024-01-25T10:02:00Z"
      }
    }
  }
}
```

### meeting.participant_left

Triggered when a participant leaves the meeting.

```json
{
  "event": "meeting.participant_left",
  "payload": {
    "account_id": "abcD3ojkdbjfg",
    "object": {
      "id": 1234567890,
      "uuid": "abcdefgh-1234-5678-abcd-1234567890ab",
      "participant": {
        "id": "participant123",
        "user_name": "John Doe",
        "leave_time": "2024-01-25T10:45:00Z",
        "leave_reason": "left the meeting"
      }
    }
  }
}
```
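
Pairing join and leave events gives each participant's time in the meeting. This sketch uses a hypothetical `AttendanceTracker` class and assumes `participant.id` is non-empty and identical across a matching join and leave.

```javascript
// Hypothetical tracker that accumulates minutes per participant per meeting.
// Assumption: participant.id matches between a join event and its leave event.
class AttendanceTracker {
  constructor() {
    this.openSessions = new Map(); // key -> join time in ms
    this.totalMinutes = new Map(); // key -> accumulated minutes
  }

  handle({ event, payload }) {
    const { uuid, participant } = payload.object;
    const key = `${uuid}:${participant.id}`;

    if (event === 'meeting.participant_joined') {
      this.openSessions.set(key, Date.parse(participant.join_time));
    } else if (event === 'meeting.participant_left') {
      const joinedAt = this.openSessions.get(key);
      if (joinedAt === undefined) return; // Leave without a recorded join
      this.openSessions.delete(key);
      const minutes = (Date.parse(participant.leave_time) - joinedAt) / 60000;
      this.totalMinutes.set(key, (this.totalMinutes.get(key) ?? 0) + minutes);
    }
  }

  minutesFor(uuid, participantId) {
    return this.totalMinutes.get(`${uuid}:${participantId}`) ?? 0;
  }
}

const tracker = new AttendanceTracker();
const uuid = 'abcdefgh-1234-5678-abcd-1234567890ab';
tracker.handle({
  event: 'meeting.participant_joined',
  payload: { object: { uuid, participant: { id: 'participant123', join_time: '2024-01-25T10:02:00Z' } } }
});
tracker.handle({
  event: 'meeting.participant_left',
  payload: { object: { uuid, participant: { id: 'participant123', leave_time: '2024-01-25T10:45:00Z' } } }
});
console.log(tracker.minutesFor(uuid, 'participant123')); // 43
```

Totals are accumulated rather than overwritten, so a participant who drops and rejoins keeps their earlier time.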

### meeting.sharing_started

Triggered when screen sharing begins.

```json
{
  "event": "meeting.sharing_started",
  "payload": {
    "account_id": "abcD3ojkdbjfg",
    "object": {
      "id": 1234567890,
      "uuid": "abcdefgh-1234-5678-abcd-1234567890ab",
      "participant": {
        "id": "participant123",
        "user_name": "John Doe"
      },
      "sharing_details": {
        "content": "screen",
        "date_time": "2024-01-25T10:15:00Z"
      }
    }
  }
}
```

### meeting.sharing_ended

Triggered when screen sharing ends.

```json
{
  "event": "meeting.sharing_ended",
  "payload": {
    "account_id": "abcD3ojkdbjfg",
    "object": {
      "id": 1234567890,
      "uuid": "abcdefgh-1234-5678-abcd-1234567890ab",
      "participant": {
        "id": "participant123",
        "user_name": "John Doe"
      }
    }
  }
}
```
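
Together, the two sharing events are enough to track who is currently presenting. A minimal sketch, assuming the participant sits at `payload.object.participant` as in the samples; `activeSharers` and `updateSharing` are hypothetical names.

```javascript
// Hypothetical state: meeting uuid -> set of participant IDs currently sharing.
const activeSharers = new Map();

// Assumption: both sharing events carry payload.object.uuid and participant.id.
function updateSharing({ event, payload }) {
  const { uuid, participant } = payload.object;

  if (event === 'meeting.sharing_started') {
    if (!activeSharers.has(uuid)) activeSharers.set(uuid, new Set());
    activeSharers.get(uuid).add(participant.id);
  } else if (event === 'meeting.sharing_ended') {
    const sharers = activeSharers.get(uuid);
    if (!sharers) return; // No share was recorded for this meeting
    sharers.delete(participant.id);
    if (sharers.size === 0) activeSharers.delete(uuid); // Drop empty entries
  }
}

const share = { object: { uuid: 'meeting-uuid', participant: { id: 'participant123' } } };
updateSharing({ event: 'meeting.sharing_started', payload: share });
console.log(activeSharers.get('meeting-uuid').has('participant123')); // true
```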

## Recording Events

### recording.started

Triggered when cloud recording starts.

```json
{
  "event": "recording.started",
  "payload": {
    "account_id": "abcD3ojkdbjfg",
    "object": {
      "id": 1234567890,
      "uuid": "abcdefgh-1234-5678-abcd-1234567890ab",
      "host_id": "xyz789",
      "topic": "Weekly Team Sync",
      "start_time": "2024-01-25T10:00:00Z",
      "recording_start": "2024-01-25T10:01:00Z"
    }
  }
}
```

### recording.stopped

Triggered when cloud recording stops (paused or ended).

```json
{
  "event": "recording.stopped",
  "payload": {
    "account_id": "abcD3ojkdbjfg",
    "object": {
      "id": 1234567890,
      "uuid": "abcdefgh-1234-5678-abcd-1234567890ab",
      "recording_start": "2024-01-25T10:01:00Z",
      "recording_end": "2024-01-25T11:00:00Z"
    }
  }
}
```

### recording.completed

Triggered when a cloud recording has finished processing and is ready for download.

```json
{
  "event": "recording.completed",
  "payload": {
    "account_id": "abcD3ojkdbjfg",
    "object": {
      "id": 1234567890,
      "uuid": "abcdefgh-1234-5678-abcd-1234567890ab",
      "host_id": "xyz789",
      "topic": "Weekly Team Sync",
      "start_time": "2024-01-25T10:00:00Z",
      "duration": 60,
      "total_size": 157286400,
      "recording_count": 2,
      "recording_files": [
        {
          "id": "file123",
          "meeting_id": "abcdefgh-1234-5678-abcd-1234567890ab",
          "recording_start": "2024-01-25T10:01:00Z",
          "recording_end": "2024-01-25T11:00:00Z",
          "file_type": "MP4",
          "file_size": 104857600,
          "download_url": "https://zoom.us/rec/download/...",
          "status": "completed"
        },
        {
          "id": "file124",
          "file_type": "TRANSCRIPT",
          "file_size": 52428800,
          "download_url": "https://zoom.us/rec/download/..."
        }
      ]
    }
  }
}
```
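
Because `recording_files` mixes file types, a handler usually picks out only the ones it needs. This sketch uses a hypothetical `selectFiles` helper.

```javascript
// Hypothetical helper: keep files of the wanted types and report their size in MiB.
function selectFiles(recording, wantedTypes) {
  return recording.recording_files
    .filter((file) => wantedTypes.includes(file.file_type))
    .map((file) => ({
      id: file.id,
      url: file.download_url,
      sizeMiB: file.file_size / (1024 * 1024)
    }));
}

const recording = {
  recording_files: [
    { id: 'file123', file_type: 'MP4', file_size: 104857600, download_url: 'https://zoom.us/rec/download/...', status: 'completed' },
    { id: 'file124', file_type: 'TRANSCRIPT', file_size: 52428800, download_url: 'https://zoom.us/rec/download/...' }
  ]
};
const videos = selectFiles(recording, ['MP4']);
console.log(videos[0].id, videos[0].sizeMiB); // file123 100
```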

### recording.trashed

Triggered when a recording is moved to the trash.

### recording.deleted

Triggered when a recording is permanently deleted.

### recording.recovered

Triggered when a recording is restored from the trash.
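
These events can be treated as state transitions for a locally stored recording status. A minimal sketch in which the state names and `nextRecordingState` are hypothetical, and permanent deletion is assumed to be final:

```javascript
// Hypothetical local states keyed by the event that produces them.
const STATE_BY_EVENT = new Map([
  ['recording.completed', 'available'],
  ['recording.trashed', 'trashed'],
  ['recording.recovered', 'available'],
  ['recording.deleted', 'deleted']
]);

// Assumption: once deleted, a recording never comes back, so later events are ignored.
function nextRecordingState(current, eventType) {
  if (current === 'deleted') return current;
  return STATE_BY_EVENT.get(eventType) ?? current; // Unrelated events keep the state
}

const finalState = ['recording.completed', 'recording.trashed', 'recording.recovered']
  .reduce(nextRecordingState, 'processing');
console.log(finalState); // available
```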

## User Events

### user.created

Triggered when a new user is added to the account.

```json
{
  "event": "user.created",
  "payload": {
    "account_id": "abcD3ojkdbjfg",
    "object": {
      "id": "user789",
      "first_name": "Jane",
      "last_name": "Smith",
      "email": "jane.smith@example.com",
      "type": 2,
      "created_at": "2024-01-25T09:00:00Z"
    }
  }
}
```

### user.updated

Triggered when user details are changed.

```json
{
  "event": "user.updated",
  "payload": {
    "account_id": "abcD3ojkdbjfg",
    "object": {
      "id": "user789",
      "first_name": "Jane",
      "last_name": "Smith-Jones"
    },
    "old_object": {
      "last_name": "Smith"
    }
  }
}
```

### user.deleted

Triggered when a user is removed from the account.

```json
{
  "event": "user.deleted",
  "payload": {
    "account_id": "abcD3ojkdbjfg",
    "object": {
      "id": "user789",
      "email": "jane.smith@example.com"
    }
  }
}
```

### user.deactivated

Triggered when a user is deactivated.

### user.activated

Triggered when a user is activated.
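
The user events can keep a local copy of the account's users in sync. This sketch uses a hypothetical `applyUserEvent` helper and `active` flag, and assumes that `user.activated` and `user.deactivated` identify the user by `payload.object.id` like the other user events.

```javascript
// Hypothetical helper: apply one user event to a Map of user ID -> user record.
// Assumption: every user event identifies the user by payload.object.id.
function applyUserEvent(users, { event, payload }) {
  const user = payload.object;
  const existing = users.get(user.id) ?? {};

  switch (event) {
    case 'user.created':
    case 'user.updated':
      // Merge so fields absent from the event keep their stored values
      users.set(user.id, { ...existing, ...user });
      break;
    case 'user.activated':
    case 'user.deactivated':
      users.set(user.id, { ...existing, ...user, active: event === 'user.activated' });
      break;
    case 'user.deleted':
      users.delete(user.id);
      break;
  }
}

const users = new Map();
applyUserEvent(users, {
  event: 'user.created',
  payload: { object: { id: 'user789', last_name: 'Smith', email: 'jane.smith@example.com' } }
});
applyUserEvent(users, {
  event: 'user.updated',
  payload: { object: { id: 'user789', last_name: 'Smith-Jones' } }
});
console.log(users.get('user789').last_name); // Smith-Jones
```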

## Webinar Events

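### webinar.created

Triggered when a webinar is scheduled.

### webinar.updated

Triggered when webinar settings are changed.

### webinar.deleted

Triggered when a webinar is deleted.

### webinar.started

Triggered when a webinar begins.

### webinar.ended

Triggered when a webinar ends.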

### webinar.registration_created

Triggered when someone registers for a webinar.

```json
{
  "event": "webinar.registration_created",
  "payload": {
    "account_id": "abcD3ojkdbjfg",
    "object": {
      "id": 9876543210,
      "uuid": "webinar-uuid-here",
      "registrant": {
        "id": "registrant123",
        "email": "attendee@example.com",
        "first_name": "Attendee",
        "last_name": "User",
        "join_url": "https://zoom.us/w/..."
      }
    }
  }
}
```

## Event Handling Example

```javascript
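// Assumes `ws` is an already-connected client exposing `.on('message', ...)`
// (for example, from the `ws` npm package). Helpers such as notifyCalendarService,
// updateMeetingStatus, and downloadRecordings are placeholders for your own code.
const eventHandlers = {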
  // Meeting events
  'meeting.created': (payload) => {
    console.log(`New meeting: ${payload.object.topic}`);
    notifyCalendarService(payload.object);
  },
  
  'meeting.started': (payload) => {
    console.log(`Meeting started: ${payload.object.topic}`);
    updateMeetingStatus(payload.object.id, 'in_progress');
  },
  
  'meeting.ended': (payload) => {
    console.log(`Meeting ended: ${payload.object.uuid}`);
    updateMeetingStatus(payload.object.id, 'completed');
    calculateAttendance(payload.object);
  },
  
  'meeting.participant_joined': (payload) => {
    const { participant } = payload.object;
    console.log(`${participant.user_name} joined`);
    trackAttendance(payload.object.id, participant);
  },
  
  // Recording events
  'recording.completed': (payload) => {
    console.log(`Recording ready: ${payload.object.topic}`);
    downloadRecordings(payload.object.recording_files);
  },
  
  // User events
  'user.created': (payload) => {
    console.log(`New user: ${payload.object.email}`);
    sendWelcomeEmail(payload.object);
  }
};

ws.on('message', (data) => {
  const event = JSON.parse(data);
  const handler = eventHandlers[event.event];
  
  if (handler) {
    handler(event.payload);
  } else {
    console.log(`Unhandled event: ${event.event}`);
  }
});
```

## Subscribing to Events

Configure which events to receive in your Zoom Marketplace app:

1. Go to **Feature** → **Event Subscriptions**
2. Select **WebSockets** as the method type
3. Check the events you want to receive
4. Save the subscription

**Note:** You can modify subscriptions at any time. Changes take effect immediately.

## Event Filtering

If you're receiving too many events, try one or more of these approaches:

1. **Subscribe selectively** - Only subscribe to events you need
2. **Filter in handler** - Drop events that don't match your criteria
3. **Use multiple subscriptions** - Route different events to different handlers

```javascript
// Filter example: Only process events for specific hosts
ws.on('message', (data) => {
  const event = JSON.parse(data);
  
  // Only process meetings from specific hosts
  const allowedHosts = ['host1@example.com', 'host2@example.com'];
  
  if (event.event.startsWith('meeting.') && 
      event.payload.object.host_id &&
      !allowedHosts.includes(getHostEmail(event.payload.object.host_id))) {
    return; // Skip this event
  }
  
  processEvent(event);
});
```
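
Routing different events to different handlers can also be done in client code, by dispatching on the prefix before the first dot (`meeting`, `recording`, `user`, `webinar`). This is a client-side alternative to configuring multiple subscriptions; `createRouter` and its handlers are hypothetical.

```javascript
// Hypothetical router: dispatch each event by its category prefix.
// Returns true if a handler ran, false if the event was dropped.
function createRouter(routes) {
  return (event) => {
    const [category] = event.event.split('.'); // 'meeting.started' -> 'meeting'
    const handler = routes.get(category);
    if (!handler) return false;
    handler(event);
    return true;
  };
}

const received = [];
const route = createRouter(new Map([
  ['meeting', (event) => received.push(`meeting: ${event.event}`)],
  ['recording', (event) => received.push(`recording: ${event.event}`)]
]));

route({ event: 'meeting.started' });
route({ event: 'user.created' }); // No 'user' route, so this event is dropped
console.log(received);
```

Unlike selective subscription, this does not reduce the traffic sent over the connection.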

## Resources

- **Event reference**: https://developers.zoom.us/docs/api/rest/reference/zoom-api/events/
- **WebSockets docs**: https://developers.zoom.us/docs/api/websockets/
