# Common Issues

Quick diagnostics for Zoom WebSockets event subscriptions.

## "Where Is the WebSocket URL?"

**Symptom**: You can’t find a generic `wss://...` endpoint that works for everyone.

**Reality**: Your connection is parameterized by your subscription (`subscriptionId`) and an access token.

See: [connection.md](../references/connection.md)
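
A minimal sketch of assembling a per-subscription URL, with both values passed as query parameters. The base URL and parameter names come from `connection.md`, and `build_ws_url` is a hypothetical helper.

```python
from urllib.parse import urlencode

# Base URL from connection.md.
BASE_URL = "wss://ws.zoom.us/ws"


def build_ws_url(subscription_id: str, access_token: str, base_url: str = BASE_URL) -> str:
    """Hypothetical helper: build the connection URL for one subscription."""
    # Both values go in the query string, and the token
    # parameter is named "access_token". urlencode escapes reserved characters.
    query = urlencode({"subscriptionId": subscription_id, "access_token": access_token})
    return f"{base_url}?{query}"
```

The URL embeds the token, so rebuild it after every token refresh and keep it out of logs.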

## Disconnects / Reconnect Loops

**Common causes**:
- Access token expired (typically ~1 hour).
- Single-connection limit per subscription (a new connection may close the previous one).
- No heartbeat/keep-alive handling in your client.
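
For the keep-alive case, a minimal sketch of a client-side heartbeat loop. It sends a WebSocket ping every 30 seconds, as the example in `connection.md` does; `heartbeat_loop` is a hypothetical helper, and `ping` stands in for your WebSocket client's async ping method.

```python
import asyncio
from typing import Awaitable, Callable


async def heartbeat_loop(
    ping: Callable[[], Awaitable[object]],
    stop: asyncio.Event,
    interval_s: float = 30.0,
) -> None:
    """Hypothetical helper: send a ping every interval_s until stop is set."""
    while not stop.is_set():
        await ping()
        try:
            # Wait one interval, but return early if stop is set.
            await asyncio.wait_for(stop.wait(), timeout=interval_s)
        except asyncio.TimeoutError:
            pass  # Interval elapsed; loop and send the next ping.
```

Run one loop per connection as a background task, and set `stop` when that socket closes so an old loop does not write to a dead connection.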

**Fix**:
- Refresh the access token before it expires, then reconnect with the new token.
- Implement exponential backoff (with jitter).
- Ensure only one active connection per subscription.
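
The three fixes above can be sketched as small building blocks. All names here are hypothetical; the 5-minute refresh margin, 1-second base delay, and 60-second cap are assumed values, and the jitter variant shown is "full jitter" (a random delay between zero and the capped exponential value). `connect` stands in for your own client code and is assumed to return an object with a `close()` method.

```python
import random
from typing import Any, Callable, Dict


def needs_refresh(expires_at: float, now: float, margin_s: float = 300.0) -> bool:
    """True once the token is within margin_s (assumed: 5 min) of expiry."""
    return now >= expires_at - margin_s


def backoff_delay(
    attempt: int,
    base_s: float = 1.0,   # assumed starting delay
    cap_s: float = 60.0,   # assumed upper bound
    rng: Callable[[], float] = random.random,
) -> float:
    """Exponential backoff with full jitter; attempt starts at 0."""
    # Clamp the exponent so long outages cannot overflow the float.
    ceiling = min(cap_s, base_s * 2 ** min(attempt, 30))
    return rng() * ceiling


class ConnectionRegistry:
    """Hypothetical helper: at most one open connection per subscription."""

    def __init__(self, connect: Callable[[str, str], Any]) -> None:
        # Assumption: connect(subscription_id, token) returns an object with close().
        self._connect = connect
        self._active: Dict[str, Any] = {}

    def reconnect(self, subscription_id: str, token: str) -> Any:
        # Close the previous connection before opening its replacement.
        old = self._active.pop(subscription_id, None)
        if old is not None:
            old.close()
        conn = self._connect(subscription_id, token)
        self._active[subscription_id] = conn
        return conn
```

Reset `attempt` to 0 after a connection succeeds. The registry only covers one process; if several replicas share a subscription, they need external coordination or they may keep closing each other's connections.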

## No Events Received

**Common causes**:
- The event topics you subscribed to don’t match the events you’re triggering in tests.
- The app or subscription is not enabled, or not deployed as your account settings require.

**Fix**:
- Confirm the subscribed topics in Marketplace, then trigger an event that matches one of them.
- Log raw incoming messages before parsing them, so you can tell missing events apart from parsing failures.
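
A minimal sketch of that logging step, for JSON messages with the topic in a top-level `event` field, as in the `connection.md` example. `inspect_message` and its return labels are hypothetical.

```python
import json
import logging
from typing import Set

log = logging.getLogger("ws-debug")


def inspect_message(raw: str, subscribed: Set[str]) -> str:
    """Hypothetical helper: log a raw message, then classify it."""
    # Log first, so the message is visible even if parsing fails.
    log.debug("raw message: %s", raw)
    try:
        msg = json.loads(raw)
    except json.JSONDecodeError:
        return "unparseable"
    # The topic is a top-level string field named "event".
    event = msg.get("event") if isinstance(msg, dict) else None
    if not isinstance(event, str):
        return "no-event-field"
    return "subscribed" if event in subscribed else "unexpected-topic"
```

With debug logging enabled, an empty log points at the subscription or app setup, while `unparseable` or `no-event-field` results point at your parsing.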

