# Zoom Apps SDK 5-Minute Preflight Runbook

Use this before deep debugging. It catches common Zoom Apps integration failures quickly.

## Skill Doc Standard Note

- The standard agent-skill entrypoint is `SKILL.md`.
- This runbook is a recommended operational convention, not a required skill file.
- In larger skill docs, `SKILL.md` also serves as the navigation entrypoint by convention.

## 1) Confirm App Type and Context

- Confirm the app type in Marketplace is Zoom App.
- Confirm the app is running in the context you expect (`inMeeting`, `inMainClient`, `inWebinar`, etc.).

A context mismatch often shows up as missing APIs, because API availability depends on the running context.
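A minimal sketch of that check, assuming you already have the `runningContext` string reported by the SDK. The `checkContext` helper and the expected-context list are hypothetical; swap in the contexts your app targets.

```javascript
// Hypothetical helper: compares the reported context with the ones the app expects.
function checkContext(runningContext, expectedContexts) {
  if (expectedContexts.includes(runningContext)) {
    return { ok: true, message: `running in ${runningContext}` };
  }
  return {
    ok: false,
    message: `expected ${expectedContexts.join(' or ')}, got ${runningContext}`,
  };
}

// Assumption: this example app is meant for meetings and webinars only.
const contextResult = checkContext('inMainClient', ['inMeeting', 'inWebinar']);
console.log(contextResult.message); // expected inMeeting or inWebinar, got inMainClient
```

Logging this at startup names the mismatch directly instead of leaving it to surface later as a failed API call.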

## 2) Confirm Domain Allowlist

- Allowlist the exact dev and prod domains your app uses.
- If the app panel is blank or refuses to load, check the domain allowlist first.
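One way to spot a missing entry is to compare the hosts your app loads against a local copy of the allowlist. This sketch checks for the exact host, including subdomain differences. The `findUnlistedHosts` helper and the `example.com` hosts are hypothetical.

```javascript
// Hypothetical helper: returns each distinct host that has no exact allowlist entry.
// Compares exact hostnames, so subdomain differences are reported.
function findUnlistedHosts(urls, allowlist) {
  const allowed = new Set(allowlist.map((host) => host.toLowerCase()));
  const hosts = new Set(urls.map((url) => new URL(url).hostname));
  return [...hosts].filter((host) => !allowed.has(host));
}

// Placeholder values: replace with your app's URLs and your Marketplace allowlist.
const unlisted = findUnlistedHosts(
  ['https://app.example.com/', 'https://api.example.com/api/config'],
  ['app.example.com'],
);
console.log(unlisted); // [ 'api.example.com' ]
```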

### Blank Panel Triage (60s)

- Confirm app URL is HTTPS and reachable directly in a browser.
- Confirm the exact host is allowlisted in Marketplace (including subdomain differences).
- Confirm no redirect loop (watch network tab for repeated 30x responses).
- Confirm CSP/X-Frame-Options do not block Zoom embedded browser usage.
- Confirm local tunnel URL in app config matches current active tunnel.
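The HTTPS, redirect, and header checks can be scripted. This is a sketch assuming Node.js 18+ (for the built-in `fetch`); `triageAppUrl` and its `maxHops` limit are hypothetical. It sends no cookies, so session-dependent redirects may behave differently than they do in the Zoom client.

```javascript
// Hypothetical helper: follows redirects one hop at a time and collects findings.
// `fetchFn` is injectable so the logic can be exercised without a network.
async function triageAppUrl(startUrl, fetchFn = fetch, maxHops = 10) {
  const findings = [];
  const seen = new Set();
  let url = new URL(startUrl).href;

  for (let hop = 0; hop <= maxHops; hop++) {
    if (seen.has(url)) return [...findings, `redirect loop at ${url}`];
    seen.add(url);
    if (new URL(url).protocol !== 'https:') findings.push(`not HTTPS: ${url}`);

    const res = await fetchFn(url, { redirect: 'manual' });
    const location = res.headers.get('location');
    if (res.status >= 300 && res.status < 400 && location) {
      url = new URL(location, url).href; // Resolves relative Location values.
      continue;
    }

    if (res.status !== 200) findings.push(`HTTP ${res.status} at ${url}`);
    // Framing headers are reported for manual review, not judged here.
    const xfo = res.headers.get('x-frame-options');
    if (xfo) findings.push(`review X-Frame-Options: ${xfo}`);
    const csp = res.headers.get('content-security-policy') || '';
    if (csp.includes('frame-ancestors')) findings.push('review CSP frame-ancestors');
    return findings;
  }
  return [...findings, `more than ${maxHops} redirects`];
}

if (process.env.ZOOM_APP_URL) {
  triageAppUrl(process.env.ZOOM_APP_URL).then(console.log).catch(console.error);
}
```

An empty array means these checks found nothing; the allowlist and tunnel URL still need a look in Marketplace.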

## 3) Confirm In-Client OAuth Setup

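- Confirm your redirect/callback handling matches the Zoom Apps in-client OAuth flow.
- If you use `state` or PKCE, confirm the returned `state` matches the one you issued and the code verifier matches the challenge you sent.
- Confirm the granted scopes, and re-authorize after any scope change.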
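A minimal server-side sketch of the `state`, PKCE, and scope checks, assuming Node.js, the generic S256 method from RFC 7636, and a space-separated scope string as in OAuth 2.0. Confirm the challenge format against Zoom's OAuth docs. All helper names here are hypothetical.

```javascript
const { createHash, randomBytes, timingSafeEqual } = require('node:crypto');

// RFC 7636 S256: base64url(SHA-256(verifier)). Assumption: your flow uses S256.
function s256Challenge(codeVerifier) {
  return createHash('sha256').update(codeVerifier).digest('base64url');
}

// Hypothetical helper: keep `state` and `codeVerifier` in the server-side session.
function createAuthRequest() {
  const codeVerifier = randomBytes(32).toString('base64url'); // 43 characters
  return {
    state: randomBytes(16).toString('hex'),
    codeVerifier,
    codeChallenge: s256Challenge(codeVerifier),
  };
}

// Hypothetical helper: constant-time comparison of issued and returned state.
function stateMatches(issued, returned) {
  if (typeof returned !== 'string') return false;
  const a = Buffer.from(issued);
  const b = Buffer.from(returned);
  return a.length === b.length && timingSafeEqual(a, b);
}

// Hypothetical helper: lists required scopes absent from the granted scope string.
function missingScopes(required, grantedScopeString) {
  const granted = new Set(grantedScopeString.split(' '));
  return required.filter((scope) => !granted.has(scope));
}

const authRequest = createAuthRequest();
console.log(stateMatches(authRequest.state, authRequest.state)); // true
```

A non-empty `missingScopes` result after a scope change usually means the token predates the change and the user needs to re-authorize.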

## 4) Confirm SDK Capability Usage

- Call an API only when the current running context and capability set support it.
- Inspect the `zoomSdk.config()` result to see the running context and which requested capabilities are unavailable.

### Capability Probe Snippet

Use this early in app startup to avoid calling unavailable APIs:

```javascript
import zoomSdk from '@zoom/appssdk';

async function probeSdk() {
  const config = await zoomSdk.config({
    capabilities: [
      'getSupportedJsApis',
      'getRunningContext',
      'authorize',
      'openUrl',
      'shareApp',
    ],
  });

  console.log('runningContext:', config.runningContext);
  console.log('supportedApis:', config.supportedApis || []);

  const supported = new Set(config.supportedApis || []);
  if (!supported.has('authorize')) {
    console.warn('authorize API unavailable in this context/capability set');
  }
}
```
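Once you have the list of supported API names, a small wrapper can enforce the "only call what is supported" rule in one place. This is a sketch: `createGuard` and `callIfSupported` are hypothetical, and `stubSdk` stands in for `zoomSdk` so the example runs outside the Zoom client.

```javascript
// Hypothetical helper: returns a function that skips calls to unsupported APIs.
function createGuard(sdk, supportedApis) {
  const supported = new Set(supportedApis);
  return async function callIfSupported(name, ...args) {
    if (!supported.has(name) || typeof sdk[name] !== 'function') {
      return { called: false, reason: `${name} is not supported here` };
    }
    return { called: true, result: await sdk[name](...args) };
  };
}

// Stub for illustration only; its return value is not the real SDK response.
const stubSdk = { openUrl: async ({ url }) => `opened ${url}` };
const callIfSupported = createGuard(stubSdk, ['openUrl']);

callIfSupported('shareApp').then((outcome) => console.log(outcome.reason));
// shareApp is not supported here
```

Returning a result object instead of throwing lets the UI hide or disable a feature rather than fail.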

## 5) Confirm Local Development Tunnel

- Use a stable HTTPS tunnel (ngrok or equivalent).
- Whenever the tunnel URL changes, update every Marketplace setting that references it, including the domain allowlist.
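A quick way to catch a stale entry is to compare origins. This sketch assumes you keep a local copy of the URLs entered in Marketplace; `findStaleUrls`, the field names, and the hostnames are all hypothetical.

```javascript
// Hypothetical helper: names each configured URL that is not on the active tunnel's origin.
function findStaleUrls(activeTunnelUrl, configuredUrls) {
  const activeOrigin = new URL(activeTunnelUrl).origin;
  return Object.entries(configuredUrls)
    .filter(([, url]) => new URL(url).origin !== activeOrigin)
    .map(([name]) => name);
}

// Placeholder values: the keys are labels for your own reference, not Marketplace field names.
const staleUrls = findStaleUrls('https://new-tunnel.example.com', {
  homeUrl: 'https://new-tunnel.example.com/',
  redirectUrl: 'https://old-tunnel.example.com/auth/callback',
});
console.log(staleUrls); // [ 'redirectUrl' ]
```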

## 6) Quick Probes

- The app loads inside the Zoom client without a blank panel.
- SDK initialization succeeds and reports the expected capabilities.
- The OAuth flow completes, and API calls succeed with the granted scopes.

### Copy/Paste Validation Commands

```bash
# Set ZOOM_APP_URL, ZOOM_APP_CALLBACK_URL, and ZOOM_APP_BASE_URL before running.

# 1) Verify app URL is reachable and returns HTML
curl -sS -i "$ZOOM_APP_URL"

# 2) Verify OAuth callback URL is reachable
curl -sS -i "$ZOOM_APP_CALLBACK_URL"

# 3) Verify backend token/config endpoint returns JSON (adjust the path to match your backend)
curl -sS -i "$ZOOM_APP_BASE_URL/api/config"
```

Expected: HTTP 200/3xx and valid HTML/JSON (not generic 404/502 pages).
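To apply that expectation in a script, check the content type as well as the status code. A minimal sketch, assuming you pass in the status and `Content-Type` header from each response; `evaluateProbe` is a hypothetical helper.

```javascript
// Hypothetical helper: accepts 3xx, or 200 with the expected content type.
function evaluateProbe(status, contentType, expectedType) {
  if (status >= 300 && status < 400) {
    return { ok: true, note: 'redirect: inspect the Location header' };
  }
  if (status !== 200) {
    return { ok: false, note: `unexpected HTTP ${status}` };
  }
  if (!(contentType || '').toLowerCase().includes(expectedType)) {
    return { ok: false, note: `expected ${expectedType}, got ${contentType || 'none'}` };
  }
  return { ok: true, note: 'ok' };
}

// Example input: a config endpoint that answers 200 but serves HTML.
const probeResult = evaluateProbe(200, 'text/html', 'application/json');
console.log(probeResult.note); // expected application/json, got text/html
```

The content-type check matters because a catch-all route can return the app's HTML with a 200 status for an API path that does not exist.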

## 7) Fast Decision Tree

- **Blank panel** -> check the domain allowlist, HTTPS, and CSP headers.
- **API unavailable** -> check for a wrong running context or a capability that was not granted.
- **OAuth loop/failure** -> check for a redirect, state, or scope mismatch.
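The tree can be sketched as an ordered lookup over the quick-probe results. It assumes earlier failures should be fixed first, since a blank panel hides any API or OAuth problem behind it. The `nextChecks` helper and its flag names are hypothetical.

```javascript
// Hypothetical flags, ordered so the earliest failing stage is reported first.
const DECISION_TREE = [
  ['panelLoaded', ['domain allowlist', 'HTTPS', 'CSP headers']],
  ['apisAvailable', ['running context', 'granted capabilities']],
  ['oauthCompleted', ['redirect', 'state', 'scopes']],
];

// Returns what to check for the first failed probe, or an empty list if all passed.
function nextChecks(probes) {
  const failed = DECISION_TREE.find(([flag]) => !probes[flag]);
  return failed ? failed[1] : [];
}

const checks = nextChecks({ panelLoaded: true, apisAvailable: false, oauthCompleted: false });
console.log(checks); // [ 'running context', 'granted capabilities' ]
```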

## 8) SDK Selection Guardrail

- Use the **Zoom Apps SDK** when your app runs inside the Zoom client.
- Use the **Meeting SDK** when embedding the Zoom meeting UI in your own website or app.
- If you are debugging "missing Zoom Apps APIs" in a standalone browser page, you are likely using the wrong SDK or runtime.
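One rough runtime test is to see whether `config()` completes. This sketch assumes that `config()` fails or never resolves outside the Zoom client. A failure is only a hint, since a misconfigured app inside Zoom can also fail here. The `detectZoomRuntime` helper, the timeout value, and the stub SDK are hypothetical.

```javascript
// Hypothetical helper: races config() against a timeout and reports the outcome.
// Assumption: config() rejects, throws, or hangs when not running in the Zoom client.
async function detectZoomRuntime(sdk, capabilities, timeoutMs = 3000) {
  let timer;
  const timeout = new Promise((_, reject) => {
    timer = setTimeout(() => reject(new Error('config() timed out')), timeoutMs);
  });
  try {
    const config = await Promise.race([sdk.config({ capabilities }), timeout]);
    return { configured: true, runningContext: config.runningContext };
  } catch (err) {
    return { configured: false, reason: err.message };
  } finally {
    clearTimeout(timer); // Avoids leaving a pending timer after config() settles.
  }
}

// Stub standing in for zoomSdk: it never resolves, to exercise the timeout path.
const hangingSdk = { config: () => new Promise(() => {}) };
detectZoomRuntime(hangingSdk, ['getRunningContext'], 50).then((r) => console.log(r.reason));
// config() timed out
```

In a real app, pass `zoomSdk` and your full capability list, and show an "open this in Zoom" message when `configured` is false.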
