---
name: zoom-apps-sdk
description: Reference skill for Zoom Apps SDK. Use after routing to an in-client app workflow when building web apps that run inside Zoom meetings, webinars, the main client, or Zoom Phone.
user-invocable: false
triggers:
  - "zoom app"
  - "in-meeting app"
  - "app inside zoom"
  - "zoom client app"
  - "layers api"
  - "immersive mode"
  - "camera mode"
  - "collaborate mode"
  - "appssdk"
  - "in-client oauth"
  - "zoom mail"
  - "domain allowlist"
  - "domain whitelist"
  - "url whitelisting"
  - "blank panel"
  - "runningContext"
  - "zoomSdk"
---

# Zoom Apps SDK

Background reference for web apps that run inside the Zoom client. Prefer `choose-zoom-approach` first, then route here for Layers API, Collaborate Mode, in-client OAuth, and runtime constraints.

Build web apps that run inside the Zoom client - meetings, webinars, main client, and Zoom Phone.

- **Official Documentation**: https://developers.zoom.us/docs/zoom-apps/
- **SDK Reference**: https://appssdk.zoom.us/
- **NPM Package**: https://www.npmjs.com/package/@zoom/appssdk

## Quick Links

**New to Zoom Apps? Follow this path:**

1. **[Architecture](concepts/architecture.md)** - Frontend/backend pattern, embedded browser, deep linking
2. **[Quick Start](examples/quick-start.md)** - Complete working Express + SDK app
3. **[Running Contexts](concepts/running-contexts.md)** - Where your app runs (inMeeting, inMainClient, etc.)
4. **[Zoom Apps vs Meeting SDK](concepts/meeting-sdk-vs-zoom-apps.md)** - Stop mixing app types
4. **[In-Client OAuth](examples/in-client-oauth.md)** - Seamless authorization with PKCE
5. **[API Reference](references/apis.md)** - 100+ SDK methods
6. **Integrated Index** - see the section below in this file
7. **[5-Minute Runbook](RUNBOOK.md)** - Preflight checks before deep debugging

**Reference:**
- **[API Reference](references/apis.md)** - All SDK methods by category
- **[Events Reference](references/events.md)** - All SDK event listeners
- **[Layers API](references/layers-api.md)** - Immersive and camera mode rendering
- **[OAuth Reference](references/oauth.md)** - OAuth flows for Zoom Apps
- **[Zoom Mail](references/zmail-sdk.md)** - Mail plugin integration

**Having issues?**
- App won't load in Zoom → Check [Domain Allowlist](#url-whitelisting-required) below
- SDK errors → [Common Issues](troubleshooting/common-issues.md)
- Local dev setup → [Debugging Guide](troubleshooting/debugging.md)
- Version upgrade → [Migration Guide](troubleshooting/migration.md)
- Forum-derived FAQs → [Forum Top Questions](troubleshooting/forum-top-questions.md)

**Building immersive experiences?**
- [Layers Immersive Mode](examples/layers-immersive.md) - Custom video layouts
- [Camera Mode](examples/layers-camera.md) - Virtual camera overlays

> **Need help with OAuth?** See the **[zoom-oauth](../oauth/SKILL.md)** skill for authentication flows.

## SDK Overview

The Zoom Apps SDK (`@zoom/appssdk`) provides JavaScript APIs for web apps running in Zoom's embedded browser:

- **Context APIs** - Get meeting, user, and participant info
- **Meeting Actions** - Share app, invite participants, open URLs
- **Authorization** - In-Client OAuth with PKCE (no browser redirect)
- **Layers API** - Immersive video layouts and camera mode overlays
- **Collaborate Mode** - Shared app state across participants
- **App Communication** - Message passing between app instances (main client <-> meeting)
- **Media Controls** - Virtual backgrounds, camera listing, recording control
- **UI Controls** - Expand app, notifications, popout
- **Events** - React to meeting state, participants, sharing, and more

## Prerequisites

- Zoom app configured as **"Zoom App"** type in [Marketplace](https://marketplace.zoom.us/)
- OAuth credentials (Client ID + Secret) with Zoom Apps scopes
- Web application (Node.js + Express recommended)
- **Your domain whitelisted** in the Marketplace domain allowlist
- ngrok or another HTTPS tunnel for local development
- Node.js 18+ (for the backend server)

## Quick Start

### Option A: NPM (Recommended for frameworks)

```bash
npm install @zoom/appssdk
```

```javascript
import zoomSdk from '@zoom/appssdk';

async function init() {
  try {
    const configResponse = await zoomSdk.config({
      capabilities: [
        'shareApp',
        'getMeetingContext',
        'getUserContext',
        'openUrl'
      ],
      version: '0.16'
    });

    console.log('Running context:', configResponse.runningContext);
    // 'inMeeting' | 'inMainClient' | 'inWebinar' | 'inImmersive' | ...

    const context = await zoomSdk.getMeetingContext();
    console.log('Meeting ID:', context.meetingID);
  } catch (error) {
    console.error('Not running inside Zoom:', error.message);
    showDemoMode();
  }
}
```

### Option B: CDN (Vanilla JS)

```html
<script src="https://appssdk.zoom.us/sdk.js"></script>

<script>
// CRITICAL: Do NOT declare "let zoomSdk" - the SDK defines window.zoomSdk globally
// Using "let zoomSdk = ..." causes: SyntaxError: redeclaration of non-configurable global property
let sdk = window.zoomSdk;  // Use a different variable name

async function init() {
  try {
    const configResponse = await sdk.config({
      capabilities: ['shareApp', 'getMeetingContext', 'getUserContext'],
      version: '0.16'
    });

    console.log('Running context:', configResponse.runningContext);
  } catch (error) {
    console.error('Not running inside Zoom:', error.message);
    showDemoMode();
  }
}

function showDemoMode() {
  document.body.innerHTML = '<h1>Preview Mode</h1><p>Open this app inside Zoom to use.</p>';
}

document.addEventListener('DOMContentLoaded', () => {
  init();
  setTimeout(() => { if (!sdk) showDemoMode(); }, 3000);
});
</script>
```

## Critical: Global Variable Conflict

The CDN script defines `window.zoomSdk` globally. **Do NOT redeclare it:**

```javascript
// WRONG - causes SyntaxError in Zoom's embedded browser
let zoomSdk = null;
zoomSdk = window.zoomSdk;

// CORRECT - use different variable name
let sdk = window.zoomSdk;

// ALSO CORRECT - NPM import (no conflict)
import zoomSdk from '@zoom/appssdk';
```

This applies only to the CDN approach. The NPM import creates a module-scoped variable, so there is no conflict.

## Browser Preview / Demo Mode

The SDK only functions inside the Zoom client. When the app is opened in a regular browser:
- `window.zoomSdk` exists, but `sdk.config()` throws an error
- Always wrap `config()` in try/catch and render a fallback UI
- Add a timeout (3 seconds) in case `config()` never settles
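
A minimal sketch that combines the try/catch and the timeout by racing `config()` against a timer. The helper names (`configWithTimeout`, `startApp`) and the `showFallback` callback are hypothetical; `sdk` is whichever SDK object you use (CDN or NPM).

```javascript
// Hypothetical helper: rejects if config() has not settled within timeoutMs.
async function configWithTimeout(sdk, options, timeoutMs = 3000) {
  let timer;
  const timeout = new Promise((_, reject) => {
    timer = setTimeout(() => reject(new Error('config() timed out')), timeoutMs);
  });
  try {
    return await Promise.race([sdk.config(options), timeout]);
  } finally {
    clearTimeout(timer); // Avoid a stray rejection after config() settles
  }
}

// Hypothetical entry point: returns the config response, or null after showing the fallback.
async function startApp(sdk, options, showFallback, timeoutMs = 3000) {
  try {
    return await configWithTimeout(sdk, options, timeoutMs);
  } catch (error) {
    showFallback(error);
    return null;
  }
}
```

A rejection, a missing SDK object, and a hang all end up in the same fallback path.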

## URL Whitelisting (Required)

**Your app will NOT load in Zoom unless the domain is whitelisted.**

1. Go to [Zoom Marketplace](https://marketplace.zoom.us/)
2. Open your app -> **Feature** tab
3. Under **Zoom App**, find **Add Allow List**
4. Add your domain (e.g., `yourdomain.com` for production, `xxxxx.ngrok.io` for dev)

Without this, the Zoom client shows a blank panel with no error message.

## OAuth Scopes (Required)

Capabilities require matching OAuth scopes enabled in Marketplace:

| Capability | Required Scope |
|------------|----------------|
| `getMeetingContext` | `zoomapp:inmeeting` |
| `getUserContext` | `zoomapp:inmeeting` |
| `shareApp` | `zoomapp:inmeeting` |
| `openUrl` | `zoomapp:inmeeting` |
| `sendAppInvitation` | `zoomapp:inmeeting` |
| `runRenderingContext` | `zoomapp:inmeeting` |
| `authorize` | `zoomapp:inmeeting` |
| `getMeetingParticipants` | `zoomapp:inmeeting` |

**To add scopes:** Marketplace -> Your App -> **Scopes** tab -> Add required scopes.

If a required scope is missing, the capability either fails silently or throws an error. Users must re-authorize when you add new scopes.
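
One way to spot users who need to re-authorize is to compare the scopes stored with their token against the scopes the app now needs. This sketch assumes the backend saved the granted scopes as a space-delimited string (the OAuth 2.0 `scope` format); `missingScopes` is a hypothetical helper.

```javascript
// Hypothetical helper. Assumes grantedScope is a space-delimited OAuth 2.0 scope string.
function missingScopes(grantedScope, requiredScopes) {
  const granted = new Set(grantedScope.split(' ').filter(Boolean));
  return requiredScopes.filter((scope) => !granted.has(scope));
}

// A non-empty result means the user should go through authorization again.
const needsReauthorization = missingScopes('', ['zoomapp:inmeeting']).length > 0;
```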

## Running Contexts

Your app can run on different surfaces within Zoom. `configResponse.runningContext` tells you which one:

| Context | Surface | Description |
|---------|---------|-------------|
| `inMeeting` | Meeting sidebar | Most common. Full meeting APIs available |
| `inMainClient` | Main client panel | Home tab. No meeting context APIs |
| `inWebinar` | Webinar sidebar | Host/panelist. Meeting + webinar APIs |
| `inImmersive` | Layers API | Full-screen custom rendering |
| `inCamera` | Camera mode | Virtual camera overlay |
| `inCollaborate` | Collaborate mode | Shared state context |
| `inPhone` | Zoom Phone | Phone call app |
| `inChat` | Team Chat | Chat sidebar |

See **[Running Contexts](concepts/running-contexts.md)** for context-specific behavior and APIs.
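
Because `inMainClient` has no meeting context APIs, gate those calls on the running context. A minimal sketch, assuming only `inMeeting` and `inWebinar` need meeting data in your app; `loadMeetingIfAvailable` is a hypothetical helper.

```javascript
// Assumption: these are the only contexts where this app reads meeting data.
const MEETING_CONTEXTS = new Set(['inMeeting', 'inWebinar']);

// Hypothetical helper: resolves to null instead of calling an unavailable API.
async function loadMeetingIfAvailable(sdk, runningContext) {
  if (!MEETING_CONTEXTS.has(runningContext)) {
    return null;
  }
  return sdk.getMeetingContext();
}
```

Call it with `configResponse.runningContext` and render a non-meeting view when it returns `null`.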

## SDK Initialization Pattern

Every Zoom App starts with `config()`:

```javascript
import zoomSdk from '@zoom/appssdk';

const configResponse = await zoomSdk.config({
  capabilities: [
    // List ALL APIs you will use
    'getMeetingContext',
    'getUserContext',
    'shareApp',
    'openUrl',
    'authorize',
    'onAuthorized'
  ],
  version: '0.16'
});

// configResponse contains:
// {
//   runningContext: 'inMeeting',
//   clientVersion: '5.x.x',
//   unsupportedApis: []  // APIs not supported in this client version
// }
```

**Rules:**
1. `config()` MUST be called before any other SDK method
2. Only capabilities listed in `config()` are available
3. Capabilities must match OAuth scopes in Marketplace
4. Check `unsupportedApis` for graceful degradation
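
Rules 2 and 4 can be folded into one availability check. A minimal sketch, assuming `unsupportedApis` is an array of API name strings; `initWithFeatureCheck` is a hypothetical helper.

```javascript
// Hypothetical helper: runs config() and returns a predicate for feature gating.
async function initWithFeatureCheck(sdk, capabilities) {
  // Assumption: unsupportedApis holds API names such as 'shareApp'.
  const { unsupportedApis = [] } = await sdk.config({ capabilities, version: '0.16' });
  const declared = new Set(capabilities);
  const unsupported = new Set(unsupportedApis);

  // Usable only if listed in config() AND supported by this client version.
  return (api) => declared.has(api) && !unsupported.has(api);
}
```

For example, hide the share button when the returned predicate is false for `'shareApp'` rather than letting the call fail on click.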

## In-Client OAuth (Summary)

Best UX for authorization - no browser redirect:

```javascript
// 1. Get code challenge from your backend
const { codeChallenge, state } = await fetch('/api/auth/challenge').then(r => r.json());

// 2. Trigger in-client authorization
await zoomSdk.authorize({ codeChallenge, state });

// 3. Listen for authorization result
zoomSdk.addEventListener('onAuthorized', async (event) => {
  const { code, state } = event;
  // 4. Send code to backend for token exchange
  await fetch('/api/auth/token', {
    method: 'POST',
    body: JSON.stringify({ code, state })
  });
});
```

See **[In-Client OAuth Guide](examples/in-client-oauth.md)** for complete implementation.
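
On the backend, `/api/auth/challenge` has to produce the `codeChallenge` and `state` values. A minimal sketch, assuming the S256 method from RFC 7636 (confirm which challenge method Zoom expects for your flow) and a server-side `session` object; both function names are hypothetical.

```javascript
const { createHash, randomBytes } = require('node:crypto');

// Assumption: S256, i.e. base64url(SHA-256(verifier)) without padding.
function toCodeChallenge(codeVerifier) {
  return createHash('sha256').update(codeVerifier).digest('base64url');
}

// Hypothetical handler logic: keeps the verifier server-side, returns public values.
function createAuthChallenge(session) {
  session.codeVerifier = randomBytes(32).toString('base64url'); // 43 characters
  session.state = randomBytes(16).toString('hex');
  return {
    codeChallenge: toCodeChallenge(session.codeVerifier),
    state: session.state
  };
}
```

The verifier never reaches the frontend; the backend sends it later, together with the authorization code, during the token exchange.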

## Layers API (Summary)

Build immersive video layouts and camera overlays:

```javascript
// Start immersive mode - replaces gallery view
await zoomSdk.runRenderingContext({ view: 'immersive' });

// Position participant video feeds
await zoomSdk.drawParticipant({
  participantUUID: 'user-uuid',
  x: 0, y: 0, width: 640, height: 480, zIndex: 1
});

// Add overlay images
await zoomSdk.drawImage({
  imageData: canvas.toDataURL(),
  x: 0, y: 0, width: 1280, height: 720, zIndex: 0
});

// Exit immersive mode
await zoomSdk.closeRenderingContext();
```

See **[Layers Immersive](examples/layers-immersive.md)** and **[Camera Mode](examples/layers-camera.md)**.
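
To place more than one video feed, compute the rectangles first and then call `drawParticipant()` once per tile. A minimal sketch of a near-square grid, assuming pixel coordinates and a known rendering size; `gridLayout` and `drawGrid` are hypothetical helpers.

```javascript
// Hypothetical helper: splits width x height into a near-square grid of equal tiles.
function gridLayout(participantUUIDs, width, height) {
  const cols = Math.ceil(Math.sqrt(participantUUIDs.length));
  const rows = Math.ceil(participantUUIDs.length / cols);
  const tileWidth = Math.floor(width / cols);
  const tileHeight = Math.floor(height / rows);

  return participantUUIDs.map((participantUUID, i) => ({
    participantUUID,
    x: (i % cols) * tileWidth,
    y: Math.floor(i / cols) * tileHeight,
    width: tileWidth,
    height: tileHeight,
    zIndex: 1
  }));
}

// Hypothetical helper: assumes runRenderingContext() has already succeeded.
async function drawGrid(sdk, participantUUIDs, width, height) {
  for (const tile of gridLayout(participantUUIDs, width, height)) {
    await sdk.drawParticipant(tile);
  }
}
```

Keeping the layout math separate from the SDK calls lets you test it in a regular browser or in Node.js.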

## Environment Variables

| Variable | Description | Where to Find |
|----------|-------------|---------------|
| `ZOOM_APP_CLIENT_ID` | App client ID | Marketplace -> App -> App Credentials |
| `ZOOM_APP_CLIENT_SECRET` | App client secret | Marketplace -> App -> App Credentials |
| `ZOOM_APP_REDIRECT_URI` | OAuth redirect URL | Your server URL + `/auth` |
| `SESSION_SECRET` | Cookie signing secret | Generate random string |
| `ZOOM_HOST` | Zoom host URL | `https://zoom.us` (or `https://zoomgov.com`) |
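
Checking these variables at startup turns a confusing OAuth failure into a clear error. A minimal sketch; `loadConfig`, its return shape, and treating `ZOOM_HOST` as optional with a `https://zoom.us` default are assumptions.

```javascript
const REQUIRED_ENV = [
  'ZOOM_APP_CLIENT_ID',
  'ZOOM_APP_CLIENT_SECRET',
  'ZOOM_APP_REDIRECT_URI',
  'SESSION_SECRET'
];

// Hypothetical helper: throws once, listing every missing variable.
function loadConfig(env = process.env) {
  const missing = REQUIRED_ENV.filter((name) => !env[name]);
  if (missing.length > 0) {
    throw new Error(`Missing environment variables: ${missing.join(', ')}`);
  }
  return {
    clientId: env.ZOOM_APP_CLIENT_ID,
    clientSecret: env.ZOOM_APP_CLIENT_SECRET,
    redirectUri: env.ZOOM_APP_REDIRECT_URI,
    sessionSecret: env.SESSION_SECRET,
    zoomHost: env.ZOOM_HOST || 'https://zoom.us' // Assumed default
  };
}
```

`openssl rand -hex 32` is one way to generate `SESSION_SECRET`.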

## Common APIs

| API | Description |
|-----|-------------|
| `config()` | Initialize SDK, request capabilities |
| `getMeetingContext()` | Get meeting ID, topic, status |
| `getUserContext()` | Get user name, role, participant ID |
| `getRunningContext()` | Get current running context |
| `getMeetingParticipants()` | List participants |
| `shareApp()` | Share app screen with participants |
| `openUrl({ url })` | Open URL in external browser |
| `sendAppInvitation()` | Invite users to open your app |
| `authorize()` | Trigger In-Client OAuth |
| `connect()` | Connect to other app instances |
| `postMessage()` | Send message to connected instances |
| `runRenderingContext()` | Start Layers API (immersive/camera) |
| `expandApp({ action })` | Expand/collapse app panel |
| `showNotification()` | Show notification in Zoom |

## Complete Documentation Library

### Core Concepts
- **[Architecture](concepts/architecture.md)** - Frontend/backend pattern, embedded browser, deep linking, X-Zoom-App-Context
- **[Running Contexts](concepts/running-contexts.md)** - All contexts, context-specific APIs, multi-instance communication
- **[Security](concepts/security.md)** - OWASP headers, CSP, cookie security, PKCE, token storage

### Complete Examples
- **[Quick Start](examples/quick-start.md)** - Hello World Express + SDK app
- **[In-Client OAuth](examples/in-client-oauth.md)** - PKCE authorization flow
- **[Layers Immersive](examples/layers-immersive.md)** - Custom video layouts
- **[Camera Mode](examples/layers-camera.md)** - Virtual camera overlays
- **[Collaborate Mode](examples/collaborate-mode.md)** - Shared state across participants
- **[Guest Mode](examples/guest-mode.md)** - Unauthenticated/authenticated/authorized states
- **[Breakout Rooms](examples/breakout-rooms.md)** - Room detection and cross-room state
- **[App Communication](examples/app-communication.md)** - connect + postMessage between instances

### Troubleshooting
- **[Common Issues](troubleshooting/common-issues.md)** - Quick diagnostics and error codes
- **[Debugging](troubleshooting/debugging.md)** - Local dev, ngrok, browser preview
- **[Migration](troubleshooting/migration.md)** - SDK version upgrade notes

### References
- **[API Reference](references/apis.md)** - All 100+ SDK methods
- **[Events Reference](references/events.md)** - All SDK event listeners
- **[Layers API Reference](references/layers-api.md)** - Drawing and rendering methods
- **[OAuth Reference](references/oauth.md)** - OAuth flows for Zoom Apps
- **[Zoom Mail](references/zmail-sdk.md)** - Mail plugin integration

## Sample Repositories

### Official (by Zoom)

| Repository | Type | Last Updated | Status | SDK Version |
|-----------|------|-------------|--------|-------------|
| [zoomapps-sample-js](https://github.com/zoom/zoomapps-sample-js) | Hello World (Vanilla JS) | Dec 2025 | Active | ^0.16.26 |
| [zoomapps-advancedsample-react](https://github.com/zoom/zoomapps-advancedsample-react) | Advanced (React + Redis) | Oct 2025 | Active | 0.16.0 |
| [zoomapps-customlayout-js](https://github.com/zoom/zoomapps-customlayout-js) | Layers API | Nov 2023 | Stale | ^0.16.8 |
| [zoomapps-texteditor-vuejs](https://github.com/zoom/zoomapps-texteditor-vuejs) | Collaborate (Vue + Y.js) | Oct 2023 | Stale | ^0.16.7 |
| [zoomapps-serverless-vuejs](https://github.com/zoom/zoomapps-serverless-vuejs) | Serverless (Firebase) | Aug 2024 | Stale | ^0.16.21 |
| [zoomapps-cameramode-vuejs](https://github.com/zoom/zoomapps-cameramode-vuejs) | Camera Mode | - | - | - |
| [zoomapps-workshop-sample](https://github.com/zoom/zoomapps-workshop-sample) | Workshop | - | - | - |

**Recommended for new projects:** Use `@zoom/appssdk` version `^0.16.26`.

### Community

| Type | Repository | Description |
|------|------------|-------------|
| Library | [harvard-edtech/zaccl](https://github.com/harvard-edtech/zaccl) | Zoom App Complete Connection Library |

**Full list**: See [general/references/community-repos.md](../general/references/community-repos.md)

### Learning Path

1. **Start**: `zoomapps-sample-js` - Simplest, most up-to-date
2. **Advanced**: `zoomapps-advancedsample-react` - Comprehensive (In-Client OAuth, Guest Mode, Collaborate)
3. **Specialized**: Pick based on feature (Layers, Serverless, Camera Mode)

## Critical Gotchas (From Real Development)

### 1. Global Variable Conflict
The CDN script defines `window.zoomSdk`. Declaring `let zoomSdk` in your code causes `SyntaxError: redeclaration of non-configurable global property`. Use `let sdk = window.zoomSdk` or the NPM import.

### 2. Domain Allowlist
Your app URL **must** be in the Marketplace domain allowlist. Without it, Zoom shows a blank panel with no error. Also add `appssdk.zoom.us` and any CDN domains you use.

### 3. Capabilities Must Be Listed
Only APIs listed in `config({ capabilities: [...] })` are available. Calling an unlisted API throws an error. This is also true for event listeners.

### 4. SDK Only Works Inside Zoom
`zoomSdk.config()` throws outside the Zoom client. Always wrap in try/catch with browser fallback:
```javascript
try { await zoomSdk.config({...}); } catch { showBrowserPreview(); }
```

### 5. ngrok URL Changes
Free ngrok URLs change on restart. Each time, you must update four places in Marketplace: Home URL, Redirect URL, OAuth Allow List, and Domain Allow List. Consider a paid ngrok plan for a stable subdomain.
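
A small script can derive all four values from the new tunnel URL so none is forgotten. In this sketch the Home URL is the tunnel URL, the redirect lives at `/auth`, and the OAuth Allow List holds the tunnel URL; `marketplaceSettings` is a hypothetical helper.

```javascript
// Hypothetical helper: values to paste into Marketplace after a tunnel restart.
function marketplaceSettings(tunnelUrl) {
  const { origin, hostname } = new URL(tunnelUrl);
  const redirectUrl = `${origin}/auth`;
  return {
    homeUrl: origin,
    redirectUrl,
    oauthAllowList: [origin],
    domainAllowList: [hostname, 'appssdk.zoom.us'] // Add any CDN domains you use
  };
}

console.log(marketplaceSettings('https://xxxxx.ngrok.io'));
```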

### 6. In-Client OAuth vs Web OAuth
Use `zoomSdk.authorize()` (In-Client) for the best UX, since it avoids a browser redirect. Fall back to the web redirect only for the initial install from Marketplace.

### 7. Camera Mode CEF Race Condition
Camera mode uses CEF (Chromium Embedded Framework), which takes time to initialize. `drawImage`/`drawWebView` may fail if called too early. Retry with exponential backoff.
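
A minimal sketch of that retry loop. `retryWithBackoff` is a hypothetical helper, and the defaults (5 attempts, 200 ms base delay) are assumptions to tune.

```javascript
const sleep = (ms) => new Promise((resolve) => setTimeout(resolve, ms));

// Hypothetical helper: doubles the delay after each failure, rethrows the last error.
async function retryWithBackoff(operation, { maxAttempts = 5, baseDelayMs = 200 } = {}) {
  for (let attempt = 1; ; attempt++) {
    try {
      return await operation();
    } catch (error) {
      if (attempt >= maxAttempts) throw error;
      await sleep(baseDelayMs * 2 ** (attempt - 1));
    }
  }
}
```

Wrap the first draw call, for example `await retryWithBackoff(() => zoomSdk.drawImage(options))`. With the defaults, the waits are 200, 400, 800, and 1600 ms.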

### 8. Cookie Configuration
Zoom's embedded browser requires cookies with `SameSite=None` and `Secure=true`. Without this, sessions break silently.
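
A minimal sketch of the `Set-Cookie` value this implies. `sessionCookie` is a hypothetical helper; `HttpOnly`, `Path=/`, and the one-hour lifetime are assumptions added for a typical session cookie.

```javascript
// Hypothetical helper: builds a Set-Cookie header value.
function sessionCookie(name, value, maxAgeSeconds = 3600) {
  return [
    `${name}=${encodeURIComponent(value)}`,
    'Path=/',
    `Max-Age=${maxAgeSeconds}`,
    'HttpOnly',     // Assumption: frontend scripts do not need to read the cookie
    'Secure',       // A flag with no value; the cookie is sent over HTTPS only
    'SameSite=None' // Browsers reject SameSite=None without Secure
  ].join('; ');
}
```

In Express, the equivalent is `res.cookie(name, value, { sameSite: 'none', secure: true, httpOnly: true })`.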

### 9. State Validation
Always validate the OAuth `state` parameter to prevent CSRF attacks. Generate cryptographically random state, store it, and verify on callback.
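
A minimal sketch of the generate, store, and verify steps, assuming a server-side `session` object. `issueState` and `consumeState` are hypothetical helpers; single use and constant-time comparison are design choices added here.

```javascript
const { randomBytes, timingSafeEqual } = require('node:crypto');

// Hypothetical helper: generates a random state and stores it in the session.
function issueState(session) {
  session.state = randomBytes(16).toString('hex');
  return session.state;
}

// Hypothetical helper: verifies the callback state and invalidates it.
function consumeState(session, received) {
  const expected = session.state;
  delete session.state; // Single use, so a replayed callback fails
  if (typeof expected !== 'string' || typeof received !== 'string') return false;

  const a = Buffer.from(expected);
  const b = Buffer.from(received);
  // timingSafeEqual throws on length mismatch, so compare lengths first
  return a.length === b.length && timingSafeEqual(a, b);
}
```

Reject the request before the token exchange when `consumeState` returns `false`.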

## Resources

- **Official docs**: https://developers.zoom.us/docs/zoom-apps/
- **SDK reference**: https://appssdk.zoom.us/
- **NPM package**: https://www.npmjs.com/package/@zoom/appssdk
- **Developer forum**: https://devforum.zoom.us/
- **GitHub SDK source**: https://github.com/zoom/appssdk

---

**Need help?** Start with the [Integrated Index](#integrated-index) section below for complete navigation.

---

## Integrated Index

_This section was migrated from `SKILL.md`._

## Quick Start Path

**If you're new to Zoom Apps, follow this order:**

1. **Run preflight checks first** -> [RUNBOOK.md](RUNBOOK.md)

2. **Read the architecture** -> [concepts/architecture.md](concepts/architecture.md)
   - Frontend/backend pattern, embedded browser, deep linking
   - Understand how Zoom loads and communicates with your app

3. **Build your first app** -> [examples/quick-start.md](examples/quick-start.md)
   - Complete Express + SDK Hello World
   - ngrok setup for local development

4. **Understand running contexts** -> [concepts/running-contexts.md](concepts/running-contexts.md)
   - Where your app runs (inMeeting, inMainClient, inWebinar, etc.)
   - Context-specific APIs and limitations

5. **Implement OAuth** -> [examples/in-client-oauth.md](examples/in-client-oauth.md)
   - In-Client OAuth with PKCE (best UX)
   - Token exchange and storage

6. **Add features** -> [references/apis.md](references/apis.md)
   - 100+ SDK methods organized by category
   - Code examples for each

7. **Troubleshoot** -> [troubleshooting/common-issues.md](troubleshooting/common-issues.md)
   - Quick diagnostics for common problems

---

## Documentation Structure

```
zoom-apps-sdk/
├── SKILL.md                           # This file - skill overview and navigation guide
├── RUNBOOK.md                         # Preflight checks before deep debugging
│
├── concepts/                          # Core architectural patterns
│   ├── architecture.md               # Frontend/backend, embedded browser, OAuth flow
│   ├── meeting-sdk-vs-zoom-apps.md   # Zoom Apps vs Meeting SDK
│   ├── running-contexts.md           # Where your app runs + context-specific APIs
│   └── security.md                   # OWASP headers, CSP, data access layers
│
├── examples/                          # Complete working code
│   ├── quick-start.md                # Hello World - minimal Express + SDK app
│   ├── in-client-oauth.md            # In-Client OAuth with PKCE
│   ├── layers-immersive.md           # Layers API - immersive mode (custom layouts)
│   ├── layers-camera.md              # Layers API - camera mode (virtual camera)
│   ├── collaborate-mode.md           # Collaborate mode (shared state)
│   ├── guest-mode.md                 # Guest mode (unauthenticated -> authorized)
│   ├── breakout-rooms.md             # Breakout room integration
│   └── app-communication.md          # connect + postMessage between instances
│
├── troubleshooting/                   # Problem solving guides
│   ├── common-issues.md              # Quick diagnostics, error codes
│   ├── debugging.md                  # Local dev setup, ngrok, browser preview
│   ├── forum-top-questions.md        # Forum-derived FAQs
│   └── migration.md                  # SDK version migration notes
│
└── references/                        # Reference documentation
    ├── apis.md                        # Complete API reference (100+ methods)
    ├── events.md                      # All SDK events
    ├── layers-api.md                  # Layers API detailed reference
    ├── oauth.md                       # OAuth flows for Zoom Apps
    └── zmail-sdk.md                   # Zoom Mail integration
```

---

## By Use Case

### I want to build a basic Zoom App
1. [Architecture](concepts/architecture.md) - Understand the pattern
2. [Quick Start](examples/quick-start.md) - Build Hello World
3. [In-Client OAuth](examples/in-client-oauth.md) - Add authorization
4. [Security](concepts/security.md) - Required headers

### I want immersive video layouts (Layers API)
1. [Layers Immersive](examples/layers-immersive.md) - Custom video positions
2. [Layers API Reference](references/layers-api.md) - All drawing methods
3. [App Communication](examples/app-communication.md) - Sync layout across participants

### I want a virtual camera overlay
1. [Camera Mode](examples/layers-camera.md) - Camera mode rendering
2. [Layers API Reference](references/layers-api.md) - Drawing methods

### I want real-time collaboration
1. [Collaborate Mode](examples/collaborate-mode.md) - Shared state APIs
2. [App Communication](examples/app-communication.md) - Instance messaging

### I want guest/anonymous access
1. [Guest Mode](examples/guest-mode.md) - Three authorization states
2. [In-Client OAuth](examples/in-client-oauth.md) - promptAuthorize flow

### I want breakout room support
1. [Breakout Rooms](examples/breakout-rooms.md) - Room detection and state sync

### I want to sync between main client and meeting
1. [App Communication](examples/app-communication.md) - connect + postMessage
2. [Running Contexts](concepts/running-contexts.md) - Multi-instance behavior

### I want serverless deployment
1. [Quick Start](examples/quick-start.md) - Understand the base pattern first
2. Sample: [zoomapps-serverless-vuejs](https://github.com/zoom/zoomapps-serverless-vuejs) - Firebase pattern

### I want to add Zoom Mail integration
1. [Zoom Mail Reference](references/zmail-sdk.md) - REST API + mail plugins

### I'm getting errors
1. [Common Issues](troubleshooting/common-issues.md) - Quick diagnostic table
2. [Debugging](troubleshooting/debugging.md) - Local dev setup, DevTools
3. [Migration](troubleshooting/migration.md) - Version compatibility

---

## Most Critical Documents

### 1. Architecture (FOUNDATION)
**[concepts/architecture.md](concepts/architecture.md)**

Understand how Zoom Apps work: Frontend in embedded browser, backend for OAuth/API, SDK as the bridge. Without this, nothing else makes sense.

### 2. Quick Start (FIRST APP)
**[examples/quick-start.md](examples/quick-start.md)**

Complete working code. Get something running before diving into advanced features.

### 3. Common Issues (MOST COMMON PROBLEMS)
**[troubleshooting/common-issues.md](troubleshooting/common-issues.md)**

90% of Zoom Apps issues are: domain allowlist, global variable conflict, or missing capabilities.

---

## Key Learnings

### Critical Discoveries

1. **Global Variable Conflict is the #1 Gotcha**
   - CDN script defines `window.zoomSdk` globally
   - `let zoomSdk = ...` causes SyntaxError in Zoom's browser
   - Use `let sdk = window.zoomSdk` or NPM import

2. **Domain Allowlist is Non-Negotiable**
   - App shows a blank panel with no error message if the domain is not whitelisted
   - Must include your domain AND `appssdk.zoom.us` AND any CDN domains
   - ngrok URLs change on restart - must update Marketplace each time

3. **config() Gates Everything**
   - Must be called first, must list all capabilities
   - Unlisted capabilities throw errors
   - Check `unsupportedApis` for client version compatibility

4. **In-Client OAuth > Web OAuth for UX**
   - `authorize()` keeps user in Zoom (no browser redirect)
   - Web redirect only needed for initial Marketplace install
   - Always implement PKCE (code_verifier + code_challenge)

5. **Two App Instances Can Run Simultaneously**
   - Main client instance + meeting instance
   - Use `connect()` + `postMessage()` to sync between them
   - Pre-meeting setup in main client, use in meeting

6. **Camera Mode Has CEF Quirks**
   - CEF initialization takes time
   - Draw calls may fail if made before CEF is ready
   - Use retry with exponential backoff

7. **Cookie Settings Matter**
   - `SameSite=None` + `Secure=true` required
   - Without this, sessions silently fail in embedded browser
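
The two-instance sync in item 5 can be sketched as a request/response exchange. The `onMessage` event exposes the posted message as a JSON string in `event.payload`, both instances call `connect()`, and the meeting instance sends its request when `onConnect` fires. `syncSetup`, its callbacks, and the message types are hypothetical.

```javascript
// Hypothetical helper. 'connect', 'postMessage', 'onConnect', and 'onMessage' must be listed in config().
async function syncSetup(sdk, runningContext, { getSetup, applySetup }) {
  if (runningContext === 'inMainClient') {
    // Main client instance: answer requests with the pre-meeting setup
    sdk.addEventListener('onMessage', async (event) => {
      const msg = JSON.parse(event.payload);
      if (msg.type === 'requestSetup') {
        await sdk.postMessage({ payload: JSON.stringify({ type: 'setup', data: getSetup() }) });
      }
    });
    await sdk.connect();
  } else if (runningContext === 'inMeeting') {
    // Meeting instance: listen first, then connect and ask for the setup in onConnect
    sdk.addEventListener('onMessage', (event) => {
      const msg = JSON.parse(event.payload);
      if (msg.type === 'setup') applySetup(msg.data);
    });
    sdk.addEventListener('onConnect', async () => {
      await sdk.postMessage({ payload: JSON.stringify({ type: 'requestSetup' }) });
    });
    await sdk.connect();
  }
}
```

Having the meeting instance pull the data avoids sending it before anyone is listening.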

---

## Quick Reference

### "App shows blank panel"
-> [Domain Allowlist](troubleshooting/common-issues.md) - add domain to Marketplace

### "SyntaxError: redeclaration"
-> [Global Variable](troubleshooting/common-issues.md) - use `let sdk = window.zoomSdk`

### "config() throws error"
-> [Browser Preview](troubleshooting/debugging.md) - SDK only works inside Zoom

### "API call fails silently"
-> [OAuth Scopes](troubleshooting/common-issues.md) - add required scopes in Marketplace

### "How do I implement [feature]?"
-> [API Reference](references/apis.md) - find the method, check capabilities needed

### "How do I test locally?"
-> [Debugging Guide](troubleshooting/debugging.md) - ngrok + Marketplace config

---

## Document Version

Based on **@zoom/appssdk v0.16.x** (latest: 0.16.26+)

---

**Happy coding!**

Start with [Architecture](concepts/architecture.md) to understand the pattern, then [Quick Start](examples/quick-start.md) to build your first app.
