# Zoom Apps Architecture

## Overview

A Zoom App is a web application that runs inside the Zoom client's embedded browser. It consists of two parts:

- **Frontend**: Your web app loaded inside Zoom (HTML/CSS/JS + `@zoom/appssdk`)
- **Backend**: Your server handling OAuth, REST API calls, and business logic

The SDK (`@zoom/appssdk`) is the bridge between your frontend and the Zoom client.

## Architecture Diagram

```
┌─────────────────────────────────────────────────────┐
│                     ZOOM CLIENT                     │
│                                                     │
│  ┌──────────────────────────────────────────────┐   │
│  │          Embedded Browser (WebView)          │   │
│  │                                              │   │
│  │  ┌─────────────────────────────────────────┐ │   │
│  │  │        YOUR FRONTEND WEB APP            │ │   │
│  │  │                                         │ │   │
│  │  │  import zoomSdk from '@zoom/appssdk'    │ │   │
│  │  │  zoomSdk.config({...})                  │ │   │
│  │  │  zoomSdk.getMeetingContext()            │ │   │
│  │  │                                         │ │   │
│  │  │     fetch('/api/data')  ──────────────────────── YOUR BACKEND
│  │  └─────────────────────────────────────────┘ │   │    (Express/Node.js)
│  │              │                               │   │    - OAuth token exchange
│  │              │ SDK Bridge                    │   │    - REST API calls
│  │              ▼                               │   │    - Business logic
│  │     Zoom Client APIs                         │   │    - Token storage
│  │     (meeting, user, UI)                      │   │
│  └──────────────────────────────────────────────┘   │
└─────────────────────────────────────────────────────┘
```
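
The two paths in the diagram (SDK bridge to the Zoom client, HTTP to your backend) can be sketched as one startup function. This is a minimal sketch: `bootstrap` is a hypothetical name, and the `capabilities` option and the `runningContext === 'inMeeting'` check are assumptions to confirm against your SDK version.

```javascript
// Hypothetical startup helper. `zoomSdk` is the default export of '@zoom/appssdk',
// passed in so the function can also run against a stub outside the Zoom client.
async function bootstrap(zoomSdk, fetchFn = fetch) {
  // config() runs first; it declares the SDK APIs the app intends to call.
  const config = await zoomSdk.config({ capabilities: ['getMeetingContext'] });

  // Assumption: config() reports 'inMeeting' when the app runs inside a meeting.
  const meeting = config.runningContext === 'inMeeting'
    ? await zoomSdk.getMeetingContext()
    : null;

  // Backend data travels over ordinary HTTP, not over the SDK bridge.
  const response = await fetchFn('/api/data');
  if (!response.ok) {
    throw new Error(`Backend request failed: ${response.status}`);
  }

  return { meeting, data: await response.json() };
}
```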

## Embedded Browser Details

Zoom uses different browser engines per platform:

| Platform | Browser Engine | Notes |
|----------|---------------|-------|
| Windows | WebView2 (Chromium) | Modern, good DevTools |
| macOS | WKWebView (WebKit) | Safari-like behavior |
| iOS | WKWebView | Mobile viewport |
| Android | WebView | Mobile viewport |
| Some surfaces | CEF (Chromium Embedded Framework) | Used by camera mode |

**Limitations:**
- No browser extensions
- Limited `window.open` support (use `zoomSdk.openUrl()` instead)
- Browser-level storage is not shared between different apps
- CSP must allow `frame-ancestors zoom.us *.zoom.us`
- Cookies require `SameSite=None; Secure`
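
The CSP and cookie requirements above are both response headers set by your backend. A minimal sketch, assuming a Node.js or Express response object; `applyEmbedHeaders` and the cookie name `sid` are hypothetical, and `Path` and `HttpOnly` are additions rather than listed requirements.

```javascript
// Hypothetical helper: `res` is a Node.js http.ServerResponse (or Express response).
function applyEmbedHeaders(res, sessionId) {
  // Only the frame-ancestors directive is shown; merge it into your full policy.
  res.setHeader('Content-Security-Policy', 'frame-ancestors zoom.us *.zoom.us');

  // SameSite=None is only accepted together with Secure, so serve over HTTPS.
  // 'sid' is a hypothetical cookie name; HttpOnly hides it from page scripts.
  const value = encodeURIComponent(sessionId);
  res.setHeader('Set-Cookie', `sid=${value}; Path=/; HttpOnly; SameSite=None; Secure`);
}
```

`setHeader` replaces any existing value, so pass an array if the response needs several cookies.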

## App Lifecycle

### Initial Install (Web OAuth)

```
User clicks "Add" in Marketplace
         │
         ▼
Browser opens Zoom OAuth page
(https://zoom.us/oauth/authorize?client_id=...&code_challenge=...)
         │
         ▼
User clicks "Allow"
         │
         ▼
Zoom redirects to your redirect URI with ?code=...
         │
         ▼
Your backend exchanges code + code_verifier for access_token
         │
         ▼
Backend calls GET /v2/zoomapp/deeplink with access_token
         │
         ▼
Backend redirects user to deeplink URL
         │
         ▼
Zoom client opens, loads your frontend URL in embedded browser
         │
         ▼
Frontend calls zoomSdk.config({...})
         │
         ▼
App is ready
```
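
The `code_challenge` and `code_verifier` in this flow form a PKCE pair (RFC 7636). The sketch below shows how a backend might build the authorize URL and later redeem the code. It assumes your backend generates the authorize URL, the `S256` challenge method, and the token endpoint `https://zoom.us/oauth/token` with HTTP Basic client authentication; all function names are hypothetical.

```javascript
const crypto = require('crypto');

// PKCE S256: BASE64URL(SHA256(verifier)), without padding.
function challengeFor(codeVerifier) {
  return crypto.createHash('sha256').update(codeVerifier).digest('base64url');
}

// Hypothetical helper. Keep codeVerifier and state in the server-side session.
function startAuthorization(clientId, redirectUri) {
  const codeVerifier = crypto.randomBytes(32).toString('base64url'); // 43 characters
  const state = crypto.randomBytes(16).toString('hex'); // Compare on the redirect (CSRF check)

  const url = new URL('https://zoom.us/oauth/authorize');
  url.search = new URLSearchParams({
    response_type: 'code',
    client_id: clientId,
    redirect_uri: redirectUri,
    state,
    code_challenge: challengeFor(codeVerifier),
    code_challenge_method: 'S256' // Assumption: S256 is used for this flow
  }).toString();

  return { url: url.toString(), codeVerifier, state };
}

// Hypothetical helper: trades the ?code=... value for tokens.
async function exchangeCode(app, code, codeVerifier, fetchFn = fetch) {
  const basic = Buffer.from(`${app.clientId}:${app.clientSecret}`).toString('base64');

  // Assumption: token endpoint URL and Basic authentication.
  const response = await fetchFn('https://zoom.us/oauth/token', {
    method: 'POST',
    headers: {
      'Authorization': `Basic ${basic}`,
      'Content-Type': 'application/x-www-form-urlencoded'
    },
    body: new URLSearchParams({
      grant_type: 'authorization_code',
      code,
      redirect_uri: app.redirectUri,
      code_verifier: codeVerifier
    }).toString()
  });

  if (!response.ok) {
    throw new Error(`Token exchange failed: ${response.status}`);
  }
  return response.json();
}
```

Only the challenge appears in the browser URL; the verifier stays on the backend, so an intercepted code cannot be redeemed on its own.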

### Subsequent Opens (In-Client OAuth)

```
User opens your app in Zoom client
         │
         ▼
Zoom loads your frontend URL in embedded browser
         │
         ▼
Frontend calls zoomSdk.config({...})
         │
         ▼
Frontend calls zoomSdk.authorize({ codeChallenge, state })
         │
         ▼
User approves in Zoom popup (no browser redirect)
         │
         ▼
onAuthorized event fires with authorization code
         │
         ▼
Frontend sends code to backend
         │
         ▼
Backend exchanges code + code_verifier for tokens
         │
         ▼
App is authorized
```
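
The frontend half of this flow might look like the following sketch. The routes `/api/auth/challenge` and `/api/auth/token` and the function name are hypothetical, and it assumes the `onAuthorized` event carries `code` and `state` fields.

```javascript
// Hypothetical helper. `zoomSdk` is the default export of '@zoom/appssdk'.
async function authorizeInClient(zoomSdk, fetchFn = fetch) {
  await zoomSdk.config({ capabilities: ['authorize', 'onAuthorized'] });

  // Hypothetical route: the backend keeps code_verifier and returns only the challenge.
  const challengeResponse = await fetchFn('/api/auth/challenge');
  if (!challengeResponse.ok) {
    throw new Error(`Challenge request failed: ${challengeResponse.status}`);
  }
  const { codeChallenge, state } = await challengeResponse.json();

  // Subscribe before calling authorize() so the event cannot be missed.
  const authorized = new Promise((resolve) => zoomSdk.onAuthorized(resolve));
  await zoomSdk.authorize({ codeChallenge, state });

  // Assumption: the event object includes `code` and `state`.
  const event = await authorized;
  if (event.state !== state) {
    throw new Error('OAuth state mismatch');
  }

  // Hypothetical route: the backend exchanges code + code_verifier for tokens.
  const tokenResponse = await fetchFn('/api/auth/token', {
    method: 'POST',
    headers: { 'Content-Type': 'application/json' },
    body: JSON.stringify({ code: event.code, state })
  });
  if (!tokenResponse.ok) {
    throw new Error(`Token exchange failed: ${tokenResponse.status}`);
  }
}
```

If the event never fires, this promise never settles, so a real app would likely add a timeout or cancel path.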

## Deep Linking

After web-based OAuth, your backend must request a deeplink and redirect the user to it, which opens the app in the Zoom client:

```javascript
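// Call after the token exchange; `res` is the Express response for your redirect URI.
// Uses the global fetch available in Node.js 18+.
async function redirectToZoomApp(accessToken, res) {
  const response = await fetch('https://api.zoom.us/v2/zoomapp/deeplink', {
    method: 'POST',
    headers: {
      'Authorization': `Bearer ${accessToken}`,
      'Content-Type': 'application/json'
    },
    body: JSON.stringify({ action: '' })
  });

  if (!response.ok) {
    throw new Error(`Deeplink request failed: ${response.status}`);
  }

  const { deeplink } = await response.json();
  // deeplink = 'zoommtg://zoom.us/...' or similar

  // Redirect the user to open the app in the Zoom client
  res.redirect(deeplink);
}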
```

## X-Zoom-App-Context Header

When Zoom loads your frontend, it sends an encrypted `X-Zoom-App-Context` HTTP header containing user and meeting context. Your backend decrypts it with a key derived from the client secret and can identify the user without OAuth; calling the REST API still requires OAuth tokens.

### Decryption (Node.js)

```javascript
const crypto = require('crypto');

function decryptContext(header, clientSecret) {
  const buf = Buffer.from(header, 'base64');
  const iv = buf.slice(0, 12);                    // First 12 bytes = IV
  const encryptedData = buf.slice(12, buf.length - 16); // Middle = ciphertext
  const tag = buf.slice(buf.length - 16);          // Last 16 bytes = auth tag

  const key = crypto.createHash('sha256')
    .update(clientSecret)
    .digest();

  const decipher = crypto.createDecipheriv('aes-256-gcm', key, iv);
  decipher.setAuthTag(tag);

  const decrypted = Buffer.concat([
    decipher.update(encryptedData),
    decipher.final()
  ]);

  return JSON.parse(decrypted.toString());
}

// Usage in Express middleware
app.use((req, res, next) => {
  const contextHeader = req.headers['x-zoom-app-context'];
  if (contextHeader) {
    req.zoomContext = decryptContext(contextHeader, process.env.ZOOM_APP_CLIENT_SECRET);
    // { uid: '...', aud: '...', iss: 'marketplace.zoom.us', ts: ..., ... }
  }
  next();
});
```

The decrypted context includes:
- `uid` - Zoom user ID
- `mid` - Meeting ID (if in meeting)
- `aud` - Your app's client ID
- `iss` - Issuer (`marketplace.zoom.us`)
- `ts` - Timestamp
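
These fields are worth checking before trusting `uid`. A minimal sketch: `isTrustedContext` is hypothetical.

```javascript
// Hypothetical helper: `context` is the decrypted header object.
function isTrustedContext(context, clientId) {
  if (!context || typeof context.uid !== 'string') return false;
  if (context.iss !== 'marketplace.zoom.us') return false; // Wrong issuer
  if (context.aud !== clientId) return false;              // Meant for another app

  return true;
}
```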

## Data Access Layers

Zoom Apps can access data through three layers:

| Layer | Method | Data Available | Auth Required |
|-------|--------|----------------|---------------|
| **Contextual** | SDK APIs (`getMeetingContext`, etc.) | Meeting/user/participant info | `config()` only |
| **Server-side** | REST API (via backend) | Full Zoom API (users, meetings, recordings) | OAuth tokens |
| **Header** | `X-Zoom-App-Context` header | User identity, meeting context | Client secret |
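
The layers can be combined: the header says who opened the app, and stored OAuth tokens let the backend call the REST API for that user. A minimal sketch, assuming tokens are stored by `uid` in a `Map`-like store and using `GET /v2/users/me` as the sample call; `loadProfile` and `tokenStore` are hypothetical.

```javascript
// Hypothetical helper. `zoomContext` is the decrypted header;
// `tokenStore` is an assumed Map of uid -> { access_token }.
async function loadProfile(zoomContext, tokenStore, fetchFn = fetch) {
  // Header layer: identifies the user, but grants no REST access.
  const tokens = tokenStore.get(zoomContext.uid);
  if (!tokens) {
    return { needsAuthorization: true };
  }

  // Server-side layer: the OAuth token authorizes the REST call.
  const response = await fetchFn('https://api.zoom.us/v2/users/me', {
    headers: { 'Authorization': `Bearer ${tokens.access_token}` }
  });
  if (!response.ok) {
    throw new Error(`REST call failed: ${response.status}`);
  }

  return { needsAuthorization: false, profile: await response.json() };
}
```

A `needsAuthorization` result is the cue for the frontend to start in-client OAuth. Token refresh is left out for brevity.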

## Domain Allowlist

The Zoom client will **only** load URLs from domains in your app's allowlist.

**Required domains:**
- Your app domain (e.g., `yourdomain.com`)
- `appssdk.zoom.us` (if using CDN)
- Any CDN domains (fonts, CSS, images)
- Any API domains your frontend calls directly

**Configure in:** Marketplace -> Your App -> Feature -> Zoom App -> Add Allow List

If your app domain is missing from the allowlist, the embedded browser shows a blank panel with no error message.
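
Because the failure is silent, a pre-deploy check can help catch missing entries. This sketch compares the URLs your frontend loads against a local copy of the allowlist; `findUnlistedHosts` and the sample URLs are hypothetical.

```javascript
// Hypothetical helper: returns each hostname that is absent from the allowlist, once.
function findUnlistedHosts(urls, allowlist) {
  const allowed = new Set(allowlist.map((host) => host.toLowerCase()));
  const hosts = new Set(urls.map((url) => new URL(url).hostname)); // hostname is lowercased

  return [...hosts].filter((host) => !allowed.has(host));
}

// Illustrative URLs only.
const missing = findUnlistedHosts(
  ['https://yourdomain.com/', 'https://appssdk.zoom.us/', 'https://fonts.example.com/a.css'],
  ['yourdomain.com', 'appssdk.zoom.us']
);
console.log(missing); // [ 'fonts.example.com' ]
```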

## Resources

- **Architecture docs**: https://developers.zoom.us/docs/zoom-apps/architecture/
- **Data access**: https://developers.zoom.us/docs/zoom-apps/data-access/
- **X-Zoom-App-Context**: https://developers.zoom.us/docs/zoom-apps/zoom-app-context/
