---
title: "Zoom Apps vs Meeting SDK (Common Confusion)"
---

# Zoom Apps vs Meeting SDK (Common Confusion)

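Forum pattern: developers try to apply Meeting SDK concepts inside a Zoom App, or vice versa. The two SDKs differ in who hosts whom: a Zoom App runs inside the Zoom client, while the Meeting SDK puts the Zoom meeting inside your own app.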

## Zoom Apps (Apps SDK)

Use when you want a **web app that runs inside the Zoom client**. Its surfaces and features include:

- in-meeting panel
- main client
- webinar contexts
- Layers API (immersive / camera mode)
- collaborate mode (shared state)

The app runs in Zoom’s embedded browser and interacts with the meeting through the capabilities (APIs and events) it requests from `@zoom/appssdk`.
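
A minimal sketch of how a Zoom App might request capabilities at startup and pick a view for the surface it is running in. The shape of the `config()` call and its result, the capability names, and the running-context strings are assumptions to check against the `@zoom/appssdk` reference for your version. `AppsSdkLike`, `View`, `viewForContext`, and `startZoomApp` are hypothetical names.

```typescript
// Hypothetical interface: only the slice of the Apps SDK this sketch relies on.
// Assumption: config() resolves with runningContext and unsupportedApis.
interface AppsSdkLike {
  config(options: {
    capabilities: string[];
    version: string;
  }): Promise<{ runningContext: string; unsupportedApis: string[] }>;
}

// Hypothetical view names for this example app.
type View =
  | "meeting-panel"
  | "main-client"
  | "webinar"
  | "layers"
  | "collaborate"
  | "unsupported";

// Map the running context reported by the client to a view.
// Assumption: these context strings match your SDK version.
function viewForContext(runningContext: string): View {
  switch (runningContext) {
    case "inMeeting":
      return "meeting-panel";
    case "inMainClient":
      return "main-client";
    case "inWebinar":
      return "webinar";
    case "inImmersive":
    case "inCamera":
      return "layers";
    case "inCollaborate":
      return "collaborate";
    default:
      return "unsupported";
  }
}

// Request capabilities, warn about any the client rejects, then choose a view.
async function startZoomApp(sdk: AppsSdkLike): Promise<View> {
  const { runningContext, unsupportedApis } = await sdk.config({
    capabilities: ["getMeetingContext", "shareApp"], // assumed capability names
    version: "0.16",
  });
  if (unsupportedApis.length > 0) {
    console.warn(`Unsupported APIs: ${unsupportedApis.join(", ")}`);
  }
  return viewForContext(runningContext);
}
```

Passing the SDK in as a parameter lets you exercise the logic with a stub outside the Zoom client. In the real app you would pass the object from `@zoom/appssdk`, with a thin adapter if its types differ from `AppsSdkLike`.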

## Meeting SDK

Use when you want to **embed the Zoom meeting experience in your own app** (outside the Zoom client):

- your website or desktop app hosts the meeting UI
- you generate the SDK signature server-side, so the secret used to sign it never reaches the client
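
A minimal sketch of server-side signature generation in Node.js, assuming the signature is an HS256-signed JWT. The claim names are `sdkKey`, `mn`, `role`, and `tokenExp`. The role values, the 30-second backdating, and the two-hour lifetime are assumptions to verify against the Meeting SDK authorization docs. `encodeSegment` and `createMeetingSdkSignature` are hypothetical helpers.

```typescript
import { Buffer } from "node:buffer";
import { createHmac } from "node:crypto";

// Hypothetical helper: serialize an object as a base64url-encoded JWT segment.
function encodeSegment(value: object): string {
  return Buffer.from(JSON.stringify(value)).toString("base64url");
}

// Hypothetical helper. Run on the server only, since it needs the secret.
function createMeetingSdkSignature(
  clientId: string,
  clientSecret: string,
  meetingNumber: string,
  role: 0 | 1, // assumption: 0 = participant, 1 = host
  nowSeconds: number = Math.floor(Date.now() / 1000),
): string {
  const iat = nowSeconds - 30; // backdate slightly to tolerate clock skew
  const exp = iat + 2 * 60 * 60; // assumed two-hour lifetime

  const header = { alg: "HS256", typ: "JWT" };
  // Claim names expected by the Meeting SDK.
  const payload = {
    sdkKey: clientId,
    mn: meetingNumber,
    role,
    iat,
    exp,
    tokenExp: exp,
  };

  // The JWT signature is HMAC-SHA256 over "<header>.<payload>".
  const signingInput = `${encodeSegment(header)}.${encodeSegment(payload)}`;
  const signature = createHmac("sha256", clientSecret)
    .update(signingInput)
    .digest("base64url");
  return `${signingInput}.${signature}`;
}
```

Your backend would return only the resulting token to the page or desktop app that joins the meeting. Decide `role` on the server from the authenticated user rather than trusting a value sent by the client.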

## The Practical Decision

- “I want a sidebar app inside Zoom” -> Zoom Apps SDK
- “I want to embed the Zoom meeting UI inside my product” -> Meeting SDK

If the question mixes the two (for example, “show contents in Zoom App via Meeting SDK”), first clarify which experience the developer actually wants: an app inside Zoom, or a meeting embedded in their product.

