# Running Contexts

## Overview

A Zoom App can run in multiple surfaces within the Zoom client. The `runningContext` property returned by `config()` tells you where your app is currently loaded.

```javascript
const configResponse = await zoomSdk.config({
  capabilities: ['getMeetingContext', 'getUserContext', ...],
  version: '0.16'
});

console.log(configResponse.runningContext);
// 'inMeeting' | 'inMainClient' | 'inWebinar' | 'inImmersive' | ...
```

## All Running Contexts

| Context | Surface | Meeting APIs | User APIs | Layers APIs | Notes |
|---------|---------|-------------|-----------|-------------|-------|
| `inMeeting` | Meeting sidebar | Yes | Yes | Yes | Most common context |
| `inMainClient` | Main client panel | No | Yes | No | Home tab, no meeting running |
| `inWebinar` | Webinar sidebar | Yes | Yes | Yes | Initially host and panelists only |
| `inImmersive` | Layers full-screen | Limited | Yes | Yes | Entered after `runRenderingContext()` |
| `inCamera` | Camera mode | Limited | Yes | Camera only | Virtual camera overlay |
| `inCollaborate` | Collaborate mode | Yes | Yes | No | Shared state context |
| `inPhone` | Zoom Phone | No | Yes | No | Phone call app surface |
| `inChat` | Team Chat | No | Yes | No | Chat sidebar |
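
The table can be encoded as a lookup so UI code does not repeat the same context checks. This is a minimal sketch: `CONTEXT_SUPPORT`, `supportLevel`, and the level strings are hypothetical app-side names, not part of the SDK.

```javascript
// Hypothetical app-side copy of the table; keep it in sync with the docs
const CONTEXT_SUPPORT = {
  inMeeting:     { meeting: 'yes',     user: 'yes', layers: 'yes' },
  inMainClient:  { meeting: 'no',      user: 'yes', layers: 'no' },
  inWebinar:     { meeting: 'yes',     user: 'yes', layers: 'yes' },
  inImmersive:   { meeting: 'limited', user: 'yes', layers: 'yes' },
  inCamera:      { meeting: 'limited', user: 'yes', layers: 'cameraOnly' },
  inCollaborate: { meeting: 'yes',     user: 'yes', layers: 'no' },
  inPhone:       { meeting: 'no',      user: 'yes', layers: 'no' },
  inChat:        { meeting: 'no',      user: 'yes', layers: 'no' }
};

// Hypothetical helper: contexts missing from the table fall back to 'no'
function supportLevel(runningContext, apiGroup) {
  return CONTEXT_SUPPORT[runningContext]?.[apiGroup] ?? 'no';
}

console.log(supportLevel('inMainClient', 'meeting')); // no
console.log(supportLevel('inCamera', 'layers')); // cameraOnly
```

A static table like this is only a first filter; `getSupportedJsApis()` reports what the running client supports.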

## Context-Specific Behavior

### inMeeting (Most Common)

The primary context. Your app appears as a sidebar panel during a meeting.

```javascript
if (configResponse.runningContext === 'inMeeting') {
  const meeting = await zoomSdk.getMeetingContext();
  console.log('Meeting ID:', meeting.meetingID);
  console.log('Topic:', meeting.meetingTopic);

  const user = await zoomSdk.getUserContext();
  console.log('Name:', user.screenName);
  console.log('Role:', user.role); // 'host' | 'coHost' | 'attendee'
}
```

**Available:** All meeting APIs, including sharing, invitations, breakout rooms, and recording.
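
As one example, sharing can be gated on this context. A minimal sketch, assuming `shareApp` was requested in `config()`; `startSharing` is a hypothetical helper.

```javascript
// Hypothetical helper; pass zoomSdk as `sdk`.
// Resolves to false, without calling the SDK, outside inMeeting.
async function startSharing(sdk, runningContext) {
  if (runningContext !== 'inMeeting') {
    return false;
  }
  await sdk.shareApp();
  return true;
}
```

Usage: `await startSharing(zoomSdk, configResponse.runningContext)`.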

### inMainClient

Your app runs in the main Zoom window, outside of a meeting. Use this context for dashboards, settings, and pre-meeting setup.

```javascript
if (configResponse.runningContext === 'inMainClient') {
  // NO meeting APIs available - getMeetingContext() will fail
  const user = await zoomSdk.getUserContext();
  console.log('Name:', user.screenName);

  // Can still use connect() to sync with meeting instance later
}
```

**Key limitation:** No meeting context, no participants, no sharing.
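
Code shared between surfaces can respect this limitation by skipping the meeting call instead of catching its failure. A minimal sketch: `MEETING_CONTEXTS` and `loadSession` are hypothetical names, and the set holds the contexts marked "Yes" under Meeting APIs in the table above.

```javascript
// Contexts with full meeting API support, per the table (hypothetical constant)
const MEETING_CONTEXTS = new Set(['inMeeting', 'inWebinar', 'inCollaborate']);

// Hypothetical helper; pass zoomSdk as `sdk`
async function loadSession(sdk, runningContext) {
  // User APIs are listed as available in every context
  const user = await sdk.getUserContext();

  // Only call getMeetingContext() where it is expected to succeed
  const meeting = MEETING_CONTEXTS.has(runningContext)
    ? await sdk.getMeetingContext()
    : null;

  return { user, meeting };
}
```

In `inMainClient`, `meeting` is `null`, so callers can branch on it directly.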

### inWebinar

Similar to `inMeeting`, but for webinars. The app is initially available only to the host and panelists.

```javascript
if (configResponse.runningContext === 'inWebinar') {
  const user = await zoomSdk.getUserContext();
  // role: 'host' | 'panelist' | 'attendee'
  if (user.role === 'attendee') {
    // Limited functionality for attendees
  }
}
```
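
One way to limit attendee functionality is to map each role to the features your UI exposes. In this sketch, the feature names, `WEBINAR_FEATURES`, and `featuresForRole` are all hypothetical; only the role values come from the snippet above.

```javascript
// Hypothetical feature lists; replace with your app's own
const WEBINAR_FEATURES = new Map([
  ['host', ['view', 'present', 'configure']],
  ['panelist', ['view', 'present']],
  ['attendee', ['view']]
]);

// Hypothetical helper: unrecognized roles get the attendee (most limited) set
function featuresForRole(role) {
  return WEBINAR_FEATURES.get(role) ?? WEBINAR_FEATURES.get('attendee');
}

console.log(featuresForRole('panelist').includes('present')); // true
console.log(featuresForRole('attendee').includes('present')); // false
```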

### inImmersive / inCamera

These are the Layers API contexts, in which your app controls how video is rendered.

- `inImmersive`: Full-screen custom layout (replaces gallery view)
- `inCamera`: Overlay on the user's camera feed

See [Layers API Reference](../references/layers-api.md) for details.
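
A minimal sketch of requesting one of these contexts, assuming `runRenderingContext()` accepts a `view` option of `'immersive'` or `'camera'` (confirm against the Layers API Reference). `VIEW_FOR_CONTEXT` and `enterLayers` are hypothetical names.

```javascript
// Assumption: these view values correspond to inImmersive and inCamera
const VIEW_FOR_CONTEXT = new Map([
  ['inImmersive', 'immersive'],
  ['inCamera', 'camera']
]);

// Hypothetical helper; pass zoomSdk as `sdk`
async function enterLayers(sdk, targetContext) {
  const view = VIEW_FOR_CONTEXT.get(targetContext);
  if (!view) {
    throw new Error(`Not a Layers context: ${targetContext}`);
  }

  // Skip the call when the Layers API is not reported as supported
  const { supportedApis } = await sdk.getSupportedJsApis();
  if (!supportedApis.includes('runRenderingContext')) {
    return false;
  }

  await sdk.runRenderingContext({ view });
  return true;
}
```

Usage: `await enterLayers(zoomSdk, 'inImmersive')`.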

## Multiple Instances

A Zoom App can have **two instances running simultaneously**:

1. **Main client instance** (`inMainClient`) - Available with or without an active meeting
2. **Meeting instance** (`inMeeting`) - Created when the user opens the app in a meeting

### Instance Communication

Use `connect()` and `postMessage()` to sync between instances:

```javascript
// Both instances call connect()
await zoomSdk.connect();

// Listen for connection
zoomSdk.addEventListener('onConnect', (event) => {
  console.log('Connected to other instance');
});

// Send data to other instance
await zoomSdk.postMessage({ type: 'settings', data: mySettings });

// Receive data from other instance
zoomSdk.addEventListener('onMessage', (event) => {
  const { type, data } = JSON.parse(event.payload);
  if (type === 'settings') {
    applySettings(data);
  }
});
```

**Pattern: Pre-Meeting Setup**

```
Main Client Instance              Meeting Instance
─────────────────────             ─────────────────
User configures settings
Store in state
                                  connect() + listen
                                  onConnect fires
onMessage('getSettings')    <--   postMessage('getSettings')
postMessage(settings)       -->   onMessage(settings)
                                  Apply settings to meeting
```
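
The pre-meeting pattern can be sketched as one function per instance. `parsePayload`, `serveSettings`, `requestSettings`, and the `{ type, data }` message shape are app-side choices.

```javascript
// payload is a JSON string
function parsePayload(event) {
  return JSON.parse(event.payload);
}

// Main client instance (hypothetical helper): answer requests with stored settings, then connect
async function serveSettings(sdk, getSettings) {
  sdk.addEventListener('onMessage', async (event) => {
    if (parsePayload(event).type === 'getSettings') {
      await sdk.postMessage({ type: 'settings', data: getSettings() });
    }
  });

  await sdk.connect();
}

// Meeting instance (hypothetical helper): listen, connect, then ask for settings
async function requestSettings(sdk, applySettings) {
  sdk.addEventListener('onMessage', (event) => {
    const { type, data } = parsePayload(event);
    if (type === 'settings') {
      applySettings(data);
    }
  });

  // The request is sent only after onConnect fires
  sdk.addEventListener('onConnect', async () => {
    await sdk.postMessage({ type: 'getSettings' });
  });

  await sdk.connect();
}
```

The meeting instance pulls settings rather than waiting for a push, because it is created later and knows when it is ready to receive them.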

## Detecting Context at Runtime

```javascript
import zoomSdk from '@zoom/appssdk';

async function init() {
  const config = await zoomSdk.config({
    capabilities: [
      'getMeetingContext', 'getUserContext', 'getRunningContext',
      'connect', 'postMessage', 'onConnect', 'onMessage',
      'shareApp', 'runRenderingContext'
    ],
    version: '0.16'
  });

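  // The init*UI() functions are app-defined
  switch (config.runningContext) {
    case 'inMeeting':
    case 'inWebinar':
      initMeetingUI();
      break;
    case 'inMainClient':
      initDashboardUI();
      break;
    case 'inImmersive':
    case 'inCamera':
      initLayersUI();
      break;
    default:
      // inCollaborate, inPhone, inChat, or any context not handled above
      initFallbackUI();
  }
}

init().catch(console.error);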
```

## Checking API Availability

Not all APIs are available in all contexts. Use `getSupportedJsApis()` to check:

```javascript
const { supportedApis } = await zoomSdk.getSupportedJsApis();

if (supportedApis.includes('authorize')) {
  // In-Client OAuth is available
  showAuthButton();
}

if (supportedApis.includes('runRenderingContext')) {
  // Layers API is available
  showLayersButton();
}
```

After calling `config()`, also check `configResponse.unsupportedApis`, which lists capabilities you requested that the current client version does not support.
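
A minimal sketch of that check, where `unsupportedApis` is an array of capability names; `usableCapabilities` is a hypothetical helper and the response object below is illustrative, not real client output.

```javascript
// Hypothetical helper: requested capabilities minus the unsupported ones.
// unsupportedApis is an array of names.
function usableCapabilities(requested, configResponse) {
  const unsupported = new Set(configResponse.unsupportedApis);
  return requested.filter((name) => !unsupported.has(name));
}

// Illustrative values standing in for a real config() call
const requested = ['getUserContext', 'shareApp', 'runRenderingContext'];
const exampleResponse = { unsupportedApis: ['runRenderingContext'] };

console.log(usableCapabilities(requested, exampleResponse).join(', '));
// getUserContext, shareApp
```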

## Resources

- **Running contexts docs**: https://developers.zoom.us/docs/zoom-apps/guides/in-client-experience/
- **Instance communication**: https://developers.zoom.us/docs/zoom-apps/guides/collaborate-mode/
