# Security

## Overview

Zoom Apps must meet security requirements for Marketplace approval. This page covers required headers, CSP configuration, TLS, cookie security, OAuth protections (PKCE and `state`), and token storage.

## Required OWASP Headers

Zoom's security review requires these HTTP headers on all responses:

| Header | Required Value | Purpose |
|--------|---------------|---------|
| `Strict-Transport-Security` | `max-age=31536000` | Force HTTPS for 1 year |
| `X-Content-Type-Options` | `nosniff` | Prevent MIME type sniffing |
| `Content-Security-Policy` | `frame-ancestors 'self' zoom.us *.zoom.us` | Allow Zoom to embed your app |
| `Referrer-Policy` | `same-origin` | Limit referrer info |
| `X-Frame-Options` | `ALLOW-FROM zoom.us` | Legacy frame control (modern browsers ignore `ALLOW-FROM` and use `frame-ancestors`) |

### Express Implementation

```javascript
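const express = require('express');
const app = express();

// Register before any routes so every response carries the headers
app.use((req, res, next) => {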
  res.setHeader('Strict-Transport-Security', 'max-age=31536000');
  res.setHeader('X-Content-Type-Options', 'nosniff');
  res.setHeader('Content-Security-Policy',
    "frame-ancestors 'self' zoom.us *.zoom.us"
  );
  res.setHeader('Referrer-Policy', 'same-origin');
  next();
});
```

**Critical:** The `frame-ancestors` CSP directive is what allows Zoom's embedded browser to load your app. Without it, the browser blocks the frame.
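
A quick self-check can catch a missing header before review. This is a minimal sketch covering the four headers the Express middleware sets; `findHeaderProblems` and `checkUrl` are hypothetical helper names, and the global `fetch` assumes Node 18 or later.

```javascript
// Expected values from the table, keyed by lowercase header name
const REQUIRED_HEADERS = {
  'strict-transport-security': 'max-age=31536000',
  'x-content-type-options': 'nosniff',
  'content-security-policy': "frame-ancestors 'self' zoom.us *.zoom.us",
  'referrer-policy': 'same-origin'
};

// Hypothetical helper: returns names of headers that are missing or lack the expected value.
// A substring match lets a longer CSP (with extra directives) still pass.
function findHeaderProblems(headers) {
  return Object.entries(REQUIRED_HEADERS)
    .filter(([name, expected]) => !(headers.get(name) || '').includes(expected))
    .map(([name]) => name);
}

// Hypothetical helper: fetches a URL (Node 18+ assumed) and checks its headers
async function checkUrl(url) {
  const response = await fetch(url);
  return findHeaderProblems(response.headers);
}
```

An empty array means all four headers are present. Run it against static assets and error pages too, since those often bypass app middleware.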

## TLS Requirements

- Serve all endpoints over HTTPS (minimum TLS 1.2)
- Redirect HTTP requests to HTTPS
- Use a valid TLS certificate from a trusted CA (self-signed certificates fail)
- ngrok provides HTTPS automatically for local development
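
The redirect and the TLS floor can be sketched as follows, assuming an Express app. `enforceHttps`, `createTlsServer`, and `publicHost` are hypothetical names; the TLS server is only needed if Node terminates TLS itself rather than a proxy or load balancer.

```javascript
const https = require('https');

// Hypothetical Express middleware factory: redirects plain HTTP to HTTPS.
// publicHost is configured, not read from the client-controlled Host header.
function enforceHttps(publicHost) {
  return (req, res, next) => {
    if (req.secure) return next();
    // 308 preserves the request method and body
    res.redirect(308, `https://${publicHost}${req.originalUrl}`);
  };
}

// Hypothetical helper: HTTPS server that rejects protocols older than TLS 1.2
function createTlsServer(app, key, cert) {
  return https.createServer({ key, cert, minVersion: 'TLSv1.2' }, app);
}
```

Behind a proxy such as ngrok, call `app.set('trust proxy', 1)` first. Otherwise `req.secure` stays false and the middleware redirects in a loop.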

## Cookie Security

Zoom's embedded browser requires specific cookie settings:

```javascript
// Express cookie-session example
app.use(require('cookie-session')({
  name: 'session',
  keys: [process.env.SESSION_SECRET],
  maxAge: 24 * 60 * 60 * 1000, // 24 hours
  sameSite: 'none',  // REQUIRED - Zoom embeds your app cross-origin
  secure: true       // REQUIRED - SameSite=None requires Secure
}));
```

**Why `SameSite=None`?** When Zoom embeds your app, the browser treats your app's requests as cross-site. Without `SameSite=None`, the browser won't send cookies to your server, and sessions break silently.
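
If you set cookies without a session library, the same attributes apply. This minimal sketch shows what the `Set-Cookie` value might look like; `buildSessionCookie` is a hypothetical helper, and `Path` and `HttpOnly` are additions assumed here as sensible defaults.

```javascript
// Hypothetical helper: builds a Set-Cookie value usable in a cross-site embed
function buildSessionCookie(name, value, maxAgeSeconds) {
  return [
    `${name}=${encodeURIComponent(value)}`,
    'Path=/',                    // Assumed: send on every route
    `Max-Age=${maxAgeSeconds}`,  // Seconds, unlike cookie-session's milliseconds
    'HttpOnly',                  // Assumed: hide the cookie from page scripts
    'SameSite=None',             // Send in cross-site contexts
    'Secure'                     // Required with SameSite=None
  ].join('; ');
}

console.log(buildSessionCookie('session', 'abc123', 24 * 60 * 60));
// session=abc123; Path=/; Max-Age=86400; HttpOnly; SameSite=None; Secure
```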

## PKCE OAuth Security

All Zoom Apps OAuth flows should use PKCE (Proof Key for Code Exchange):

```javascript
const crypto = require('crypto');

// Generate PKCE pair
const verifier = crypto.randomBytes(32).toString('hex');
const challenge = crypto.createHash('sha256')
  .update(verifier)
  .digest('base64url');

// Store verifier in session (server-side)
req.session.codeVerifier = verifier;

// Send challenge to frontend (or include in OAuth redirect URL)
res.json({ codeChallenge: challenge, state: req.session.state });
```

PKCE prevents authorization code interception attacks. The `code_verifier` never leaves your server.
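
To show where the verifier is used, here is a minimal sketch of the code exchange following standard OAuth 2.0 and PKCE parameter names. The token URL and Basic authentication are assumptions to confirm against Zoom's OAuth docs, the function names are hypothetical, and `fetch` assumes Node 18 or later.

```javascript
const crypto = require('crypto');

// Assumption: confirm this endpoint in Zoom's OAuth documentation
const TOKEN_URL = 'https://zoom.us/oauth/token';

// Illustrates the S256 check an authorization server performs (hypothetical name)
function matchesChallenge(verifier, challenge) {
  return crypto.createHash('sha256').update(verifier).digest('base64url') === challenge;
}

// Hypothetical helper: builds fetch options for the code-for-token exchange
function buildTokenRequest({ code, verifier, redirectUri, clientId, clientSecret }) {
  // Assumption: client credentials are sent with HTTP Basic auth
  const credentials = Buffer.from(`${clientId}:${clientSecret}`).toString('base64');
  return {
    method: 'POST',
    headers: {
      Authorization: `Basic ${credentials}`,
      'Content-Type': 'application/x-www-form-urlencoded'
    },
    body: new URLSearchParams({
      grant_type: 'authorization_code',
      code,
      redirect_uri: redirectUri,
      code_verifier: verifier
    }).toString()
  };
}

// Hypothetical helper: performs the exchange and returns the token response
async function exchangeCode(params) {
  const response = await fetch(TOKEN_URL, buildTokenRequest(params));
  if (!response.ok) throw new Error(`Token exchange failed: ${response.status}`);
  return response.json();
}
```

Clear the stored verifier once the exchange completes, since each authorization attempt should use a fresh pair.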

## Token Storage

**Never store tokens in the frontend (localStorage, sessionStorage, cookies).**

| Storage | When to Use | Characteristics |
|---------|-------------|----------|
| **Redis** | Multi-instance servers, production | Fast, TTL support, scalable |
| **Encrypted session** | Single server, simple apps | Tied to server process |
| **Firestore/DynamoDB** | Serverless (Firebase/Lambda) | Persistent, managed |
| **Database (encrypted)** | Complex apps with user accounts | Full control, encrypted at rest |
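
One way to encrypt tokens before they reach storage is AES-256-GCM. This is a minimal sketch, not a Zoom-mandated scheme; the function names and the `iv | tag | ciphertext` layout are assumptions, and the key is any 32-byte secret loaded from the environment.

```javascript
const crypto = require('crypto');

const IV_BYTES = 12;   // Standard GCM nonce size
const TAG_BYTES = 16;  // Default GCM auth tag size

// Hypothetical helper: returns base64(iv | tag | ciphertext); key must be 32 bytes
function encryptTokens(tokens, key) {
  const iv = crypto.randomBytes(IV_BYTES); // Fresh IV for every encryption
  const cipher = crypto.createCipheriv('aes-256-gcm', key, iv);
  const data = Buffer.concat([cipher.update(JSON.stringify(tokens), 'utf8'), cipher.final()]);
  return Buffer.concat([iv, cipher.getAuthTag(), data]).toString('base64');
}

// Hypothetical helper: throws if the key is wrong or the payload was modified
function decryptTokens(payload, key) {
  const buf = Buffer.from(payload, 'base64');
  const decipher = crypto.createDecipheriv('aes-256-gcm', key, buf.subarray(0, IV_BYTES));
  decipher.setAuthTag(buf.subarray(IV_BYTES, IV_BYTES + TAG_BYTES));
  const data = Buffer.concat([
    decipher.update(buf.subarray(IV_BYTES + TAG_BYTES)),
    decipher.final()
  ]);
  return JSON.parse(data.toString('utf8'));
}
```

The resulting string can be written to any store in the table, Redis included.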

```javascript
// Redis token storage example
const Redis = require('ioredis');
const redis = new Redis(process.env.REDIS_URL);

async function storeTokens(zoomUserId, tokens) {
  await redis.set(
    `zoom:tokens:${zoomUserId}`,
    JSON.stringify(tokens),
    'EX', tokens.expires_in // Auto-expire with token
  );
}

async function getTokens(zoomUserId) {
  const data = await redis.get(`zoom:tokens:${zoomUserId}`);
  return data ? JSON.parse(data) : null;
}
```
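
Stored access tokens expire, so reads usually go through a refresh step. This minimal sketch assumes each record carries a hypothetical `expires_at` timestamp (milliseconds) and outlives its access token; `store` (any object with `get`/`set`) and `refreshTokens` (your call to the token endpoint) are hypothetical dependencies.

```javascript
// Assumption: refresh one minute early to absorb clock skew and request latency
const REFRESH_MARGIN_MS = 60 * 1000;

// Hypothetical helper: true when the access token is expired or about to expire
function needsRefresh(record, now = Date.now()) {
  return now >= record.expires_at - REFRESH_MARGIN_MS;
}

// Hypothetical helper: returns a usable access token, refreshing when needed
async function getAccessToken(zoomUserId, store, refreshTokens) {
  const record = await store.get(zoomUserId);
  if (!record) throw new Error('No stored tokens; the user must authorize the app');
  if (!needsRefresh(record)) return record.access_token;

  const fresh = await refreshTokens(record.refresh_token);
  // Merge the response so a newly issued refresh token replaces the old one
  const updated = { ...record, ...fresh, expires_at: Date.now() + fresh.expires_in * 1000 };
  await store.set(zoomUserId, updated);
  return updated.access_token;
}
```

On multi-instance servers, consider a per-user lock around the refresh so two requests don't spend the same refresh token.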

## State Parameter (CSRF Protection)

Always validate the OAuth `state` parameter:

```javascript
const crypto = require('crypto');

// Generate state before OAuth redirect
const state = crypto.randomBytes(16).toString('hex');
req.session.oauthState = state;

// Validate state on callback
app.get('/auth', (req, res) => {
  if (req.query.state !== req.session.oauthState) {
    return res.status(403).send('Invalid state - possible CSRF attack');
  }
  // Proceed with token exchange
});
```
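
The `state` value reaches Zoom through the authorization URL, alongside the PKCE challenge. A minimal sketch using standard OAuth 2.0 and PKCE query parameters follows; the authorize URL is an assumption to confirm against Zoom's OAuth docs, and `buildAuthorizeUrl` is a hypothetical helper.

```javascript
// Assumption: confirm this endpoint in Zoom's OAuth documentation
const AUTHORIZE_URL = 'https://zoom.us/oauth/authorize';

// Hypothetical helper: builds the redirect URL; URLSearchParams handles encoding
function buildAuthorizeUrl({ clientId, redirectUri, state, codeChallenge }) {
  const url = new URL(AUTHORIZE_URL);
  url.search = new URLSearchParams({
    response_type: 'code',
    client_id: clientId,
    redirect_uri: redirectUri,
    state,                          // Echoed back on the callback
    code_challenge: codeChallenge,
    code_challenge_method: 'S256'   // Matches the SHA-256 challenge
  }).toString();
  return url.toString();
}
```

Pass the result to `res.redirect()` after saving `state` in the session.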

## Data Access Layers

| Layer | What You Access | Authorization | Risk Level |
|-------|----------------|---------------|------------|
| **SDK (contextual)** | Meeting context, user info, UI controls | `config()` capabilities | Low - scoped to current context |
| **REST API (server-side)** | Full Zoom API (users, meetings, recordings) | OAuth access tokens | Medium - broader data access |
| **X-Zoom-App-Context** | User identity, meeting info | Client secret decryption | Low - read-only identity |
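
To illustrate the third layer, here is a minimal sketch of decrypting `X-Zoom-App-Context` on the server. The cipher is AES-256-GCM, the key is the SHA-256 digest of the client secret, and the byte layout is shown in the code comment; `decryptAppContext` is a hypothetical name.

```javascript
const crypto = require('crypto');

// Hypothetical helper. Layout after base64 decoding:
// iv (first 12 bytes) | ciphertext | tag (last 16 bytes)
function decryptAppContext(header, clientSecret) {
  const buf = Buffer.from(header, 'base64');

  const iv = buf.subarray(0, 12);
  const ciphertext = buf.subarray(12, buf.length - 16);
  const tag = buf.subarray(buf.length - 16);

  // The key is the SHA-256 digest of the client secret
  const key = crypto.createHash('sha256').update(clientSecret).digest();
  const decipher = crypto.createDecipheriv('aes-256-gcm', key, iv, { authTagLength: 16 });
  decipher.setAuthTag(tag);

  // final() throws if the header was forged or modified
  const plaintext = Buffer.concat([decipher.update(ciphertext), decipher.final()]);
  return JSON.parse(plaintext.toString('utf8'));
}
```

Treat any thrown error as an unauthenticated request, and keep this code on the server so the client secret stays private.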

**Principle of least privilege:** Only request the OAuth scopes and SDK capabilities you actually need.
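
One way to audit this is to compare the scopes granted in a token response with the scopes the app uses. This minimal sketch assumes a space-delimited `scope` string as in standard OAuth 2.0; `auditScopes` and the scope names are hypothetical placeholders.

```javascript
// Hypothetical helper: compares granted scopes with the ones the app needs
function auditScopes(grantedScopeString, neededScopes) {
  const granted = grantedScopeString.split(' ').filter(Boolean);
  return {
    missing: neededScopes.filter((scope) => !granted.includes(scope)), // Calls may fail
    excess: granted.filter((scope) => !neededScopes.includes(scope))   // Candidates to remove
  };
}

// Placeholder scope names, not real Zoom scopes
const report = auditScopes('scope:a scope:b', ['scope:a', 'scope:c']);
// report.missing is ['scope:c'], report.excess is ['scope:b']
```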

## Marketplace Security Review Checklist

- [ ] All OWASP headers set on every response
- [ ] HTTPS enforced (no HTTP endpoints)
- [ ] PKCE used for OAuth flows
- [ ] State parameter validated on OAuth callbacks
- [ ] Tokens stored server-side (never in frontend)
- [ ] Token refresh implemented (access tokens expire in 1 hour)
- [ ] `SameSite=None; Secure` on cookies
- [ ] CSP includes `frame-ancestors 'self' zoom.us *.zoom.us`
- [ ] No sensitive data logged to console in production
- [ ] Environment variables for all secrets (no hardcoded credentials)
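
The last two checklist items can be partly enforced in code. In this minimal sketch, `requireEnv` and `redact` are hypothetical helpers, and the list of sensitive keys is an assumption to extend for your app.

```javascript
// Hypothetical helper: fail at startup if a required secret is not configured
function requireEnv(names, env = process.env) {
  const missing = names.filter((name) => !env[name]);
  if (missing.length > 0) {
    throw new Error(`Missing environment variables: ${missing.join(', ')}`);
  }
}

// Assumption: these keys cover the secrets that may appear in logged objects
const SENSITIVE_KEYS = new Set(['access_token', 'refresh_token', 'code', 'codeVerifier']);

// Hypothetical helper: serializes a value with sensitive fields masked at any depth
function redact(value) {
  return JSON.stringify(value, (key, val) => (SENSITIVE_KEYS.has(key) ? '[REDACTED]' : val));
}
```

Call `requireEnv(['SESSION_SECRET', 'REDIS_URL'])` before starting the server, and log `redact(obj)` instead of the raw object.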

## Resources

- **Security docs**: https://developers.zoom.us/docs/zoom-apps/security/
- **OWASP headers**: https://developers.zoom.us/docs/zoom-apps/security/owasp/
