# App Instance Communication

Sync data between the main client and meeting instances of your app using `connect()` and `postMessage()`.

## Overview

A Zoom App can run two instances simultaneously:
- **Main client instance** (`inMainClient`) - for settings and dashboards
- **Meeting instance** (`inMeeting`) - for in-meeting features

Call `connect()` to link the two instances, then `postMessage()` to send data. The receiving instance gets the data through its `onMessage` listener.
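Each instance first needs to know which side it is. A minimal sketch, assuming one bundle serves both instances; `startForContext`, `startMainClient`, and `startMeeting` are hypothetical names, not SDK calls:

```javascript
// Assumption: one bundle serves both instances. All names here are hypothetical.
function startForContext(runningContext, handlers) {
  switch (runningContext) {
    case 'inMainClient':
      return handlers.startMainClient();
    case 'inMeeting':
      return handlers.startMeeting();
    default:
      // Any other context does not take part in this pattern
      return null;
  }
}

const started = startForContext('inMeeting', {
  startMainClient: () => 'main-client',
  startMeeting: () => 'meeting'
});
console.log(started); // meeting
```

In an app, the first argument would be the `runningContext` value returned by `zoomSdk.config()`.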

## Basic Setup

```javascript
import zoomSdk from '@zoom/appssdk';

await zoomSdk.config({
  capabilities: ['connect', 'postMessage', 'onConnect', 'onMessage'],
  version: '0.16'
});

// Both instances must call connect()
await zoomSdk.connect();

// Know when the other instance connects
zoomSdk.addEventListener('onConnect', (event) => {
  console.log('Other instance connected');
});

// Send a message
await zoomSdk.postMessage({
  payload: JSON.stringify({ type: 'greeting', data: 'Hello from this instance!' })
});

// Receive messages
zoomSdk.addEventListener('onMessage', (event) => {
  const message = JSON.parse(event.payload);
  console.log('Received:', message.type, message.data);
});
```
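Because the payload travels as a JSON string, some JavaScript values do not survive the trip unchanged. A small sketch of the round trip, assuming the receiver's `event.payload` is the same string passed to `postMessage()`; `encode` and `decode` are hypothetical helpers:

```javascript
// Hypothetical helpers. Assumption: event.payload is the exact string that was sent.
function encode(message) {
  return { payload: JSON.stringify(message) };
}

function decode(event) {
  return JSON.parse(event.payload);
}

const sent = { type: 'greeting', sentAt: new Date(0), draft: undefined };
const received = decode(encode(sent));

// A Date arrives as an ISO 8601 string
console.log(received.sentAt); // 1970-01-01T00:00:00.000Z
// Properties set to undefined are dropped
console.log('draft' in received); // false
```

Sticking to strings, finite numbers, booleans, `null`, arrays, and plain objects keeps both sides in agreement.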

## Pattern: Pre-Meeting Settings

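Configure settings in the main client, then use them during the meeting. The meeting instance sends a `request-settings` message, and the main client instance replies with `settings`.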

### Main Client Instance

```javascript
// Running in inMainClient context
const config = await zoomSdk.config({
  capabilities: ['connect', 'postMessage', 'onConnect', 'onMessage', 'getRunningContext'],
  version: '0.16'
});

if (config.runningContext === 'inMainClient') {
  await zoomSdk.connect();

  // User configures settings
  const settings = {
    theme: 'dark',
    language: 'en',
    notifications: true
  };

  // When meeting instance asks for settings, send them
  zoomSdk.addEventListener('onMessage', async (event) => {
    const msg = JSON.parse(event.payload);
    if (msg.type === 'request-settings') {
      await zoomSdk.postMessage({
        payload: JSON.stringify({ type: 'settings', data: settings })
      });
    }
  });
}
```

### Meeting Instance

```javascript
// Running in inMeeting context
if (config.runningContext === 'inMeeting') {
  await zoomSdk.connect();

  let settings = null;

  zoomSdk.addEventListener('onMessage', (event) => {
    const msg = JSON.parse(event.payload);
    if (msg.type === 'settings') {
      settings = msg.data;
      applySettings(settings);
    }
  });

  // Request settings from main client instance
  zoomSdk.addEventListener('onConnect', async () => {
    await zoomSdk.postMessage({
      payload: JSON.stringify({ type: 'request-settings' })
    });
  });
}
```
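The request/reply exchange above can be exercised outside the Zoom client with an in-memory stand-in. `createFakePair` is hypothetical and not part of `@zoom/appssdk`. It assumes `onConnect` fires on both sides once both have connected, and it delivers events synchronously, so real client timing may differ:

```javascript
// Hypothetical test double, not part of @zoom/appssdk.
// Assumption: onConnect fires on both ends once both have called connect().
function createFakePair() {
  const makeEnd = () => ({ connected: false, listeners: { onConnect: [], onMessage: [] } });
  const ends = [makeEnd(), makeEnd()];
  const emit = (end, name, event) => end.listeners[name].forEach((fn) => fn(event));

  return ends.map((self, i) => {
    const peer = ends[1 - i];
    return {
      addEventListener(name, fn) {
        self.listeners[name].push(fn);
      },
      async connect() {
        self.connected = true;
        if (peer.connected) {
          emit(peer, 'onConnect', {});
          emit(self, 'onConnect', {});
        }
      },
      async postMessage({ payload }) {
        // No queue: the message is dropped unless both ends are connected
        if (self.connected && peer.connected) emit(peer, 'onMessage', { payload });
      }
    };
  });
}

const [mainClient, meeting] = createFakePair();
let applied = null;

// Main client side: answer settings requests
mainClient.addEventListener('onMessage', (event) => {
  if (JSON.parse(event.payload).type === 'request-settings') {
    mainClient.postMessage({
      payload: JSON.stringify({ type: 'settings', data: { theme: 'dark' } })
    });
  }
});

// Meeting side: ask on connect, store the reply
meeting.addEventListener('onMessage', (event) => {
  const msg = JSON.parse(event.payload);
  if (msg.type === 'settings') applied = msg.data;
});
meeting.addEventListener('onConnect', () => {
  meeting.postMessage({ payload: JSON.stringify({ type: 'request-settings' }) });
});

// The fake delivers synchronously, so no await is needed here
mainClient.connect();
meeting.connect();
console.log(applied); // { theme: 'dark' }
```

With this fake, moving both `connect()` calls above the `addEventListener()` calls leaves `applied` as `null`, because `onConnect` fires before anything is listening.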

## Message Protocol

Define one message format that both instances share, so each side can dispatch on `type`:

```javascript
// Message types
const MessageType = {
  REQUEST_SETTINGS: 'request-settings',
  SETTINGS: 'settings',
  STATE_UPDATE: 'state-update',
  ACTION: 'action'
};

// Send helper
async function send(type, data = {}) {
  await zoomSdk.postMessage({
    payload: JSON.stringify({ type, data, timestamp: Date.now() })
  });
}

// Receive handler
zoomSdk.addEventListener('onMessage', (event) => {
  const { type, data } = JSON.parse(event.payload);

  switch (type) {
    case MessageType.REQUEST_SETTINGS:
      send(MessageType.SETTINGS, currentSettings);
      break;
    case MessageType.STATE_UPDATE:
      applyState(data);
      break;
    case MessageType.ACTION:
      handleAction(data);
      break;
  }
});
```
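`JSON.parse()` throws on malformed input, and destructuring a parsed `null` throws too. One way to guard the receive handler is to validate before dispatching. A minimal sketch; `parseMessage` and `KNOWN_TYPES` are hypothetical names, and the type strings mirror `MessageType` above:

```javascript
// Hypothetical helper. The values mirror MessageType.
const KNOWN_TYPES = new Set(['request-settings', 'settings', 'state-update', 'action']);

// Returns the parsed message, or null if the payload is malformed or has an unknown type
function parseMessage(payload) {
  let message;
  try {
    message = JSON.parse(payload);
  } catch {
    return null;
  }
  if (message === null || typeof message !== 'object') return null;
  return KNOWN_TYPES.has(message.type) ? message : null;
}

console.log(parseMessage('{"type":"action","data":{}}')); // { type: 'action', data: {} }
console.log(parseMessage('not json')); // null
console.log(parseMessage('{"type":"unknown"}')); // null
```

Inside the `onMessage` listener, call `parseMessage(event.payload)` and return early on `null`.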

## Important Notes

- Messages are JSON strings (must stringify/parse)
- Both instances must call `connect()` independently
- `onConnect` fires when the other instance connects
- Messages are one-to-one (not broadcast to all participants)
- If one instance isn't running, messages are lost (no queue)
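Since there is no queue, the sender can buffer messages itself until `onConnect` fires. A sketch, assuming `onConnect` means the other instance is ready to receive; `createOutbox` is a hypothetical helper, and `sdk` stands for a configured `zoomSdk`:

```javascript
// Hypothetical helper. Assumption: onConnect means the other instance can receive.
function createOutbox(sdk) {
  const pending = [];
  let peerConnected = false;
  let flushing = false;

  // Sends queued messages one at a time, in order
  async function flush() {
    if (!peerConnected || flushing) return;
    flushing = true;
    try {
      while (pending.length > 0) {
        await sdk.postMessage(pending[0]);
        // Remove only after postMessage() resolves, so a rejected send stays queued
        pending.shift();
      }
    } finally {
      flushing = false;
    }
  }

  sdk.addEventListener('onConnect', () => {
    peerConnected = true;
    flush().catch(console.error);
  });

  // Queues the message, then sends it if the other instance has connected
  return function send(type, data = {}) {
    pending.push({ payload: JSON.stringify({ type, data, timestamp: Date.now() }) });
    return flush();
  };
}
```

Create it with `const send = createOutbox(zoomSdk)` before calling `connect()`. The buffer lives in the sender's memory and does not detect the other instance closing later, so it only covers messages sent before the first connection.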

## Resources

- **In-client experience**: https://developers.zoom.us/docs/zoom-apps/guides/in-client-experience/
