# Breakout Room Integration

Detect breakout rooms, track room changes, and sync state across rooms.

## Overview

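When a meeting uses breakout rooms, each room gets its own meeting UUID, so the UUID your app sees changes whenever the user moves between rooms. Your app needs to detect these transitions, reload room-specific state, and optionally sync shared state between rooms.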

## Key Concepts

| Property or event | Description |
|-------------------|-------------|
| `meetingUUID` | Unique per room (changes when the user enters or leaves a breakout room) |
| `parentUUID` | UUID of the main meeting (only set in breakout rooms) |
| `onBreakoutRoomChange` | Event fired when user moves between rooms |
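
The relationship between the two IDs can be sketched as a small normalizing function. `describeRoom` and the sample UUIDs are hypothetical. `parentUUID` is `null` in the main room.

```javascript
// Hypothetical helper: normalizes the two IDs so callers don't branch on a null parentUUID.
// parentUUID is null in the main room, set in breakout rooms.
function describeRoom({ meetingUUID, parentUUID }) {
  return {
    roomUUID: meetingUUID,               // differs per room
    mainUUID: parentUUID || meetingUUID, // same for every room of one meeting
    inBreakout: Boolean(parentUUID) && parentUUID !== meetingUUID
  };
}

// Placeholder UUIDs for illustration only
const mainRoom = describeRoom({ meetingUUID: 'main-1', parentUUID: null });
const breakout = describeRoom({ meetingUUID: 'room-a', parentUUID: 'main-1' });

console.log(mainRoom.mainUUID === breakout.mainUUID);  // true
console.log(mainRoom.inBreakout, breakout.inBreakout); // false true
```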

## Detecting Room Changes

```javascript
import zoomSdk from '@zoom/appssdk';

await zoomSdk.config({
  capabilities: [
    'getMeetingUUID', 'getMeetingContext',
    'onBreakoutRoomChange'
  ],
  version: '0.16'
});

// Get current room info
const { meetingUUID } = await zoomSdk.getMeetingUUID();
console.log('Current room UUID:', meetingUUID);

// Listen for room changes
zoomSdk.addEventListener('onBreakoutRoomChange', async (event) => {
  console.log('Room changed:', event);

  // Get new room UUID
  const { meetingUUID: newUUID } = await zoomSdk.getMeetingUUID();
  console.log('Now in room:', newUUID);

  // Re-initialize room-specific state (loadRoomState is your own helper, not an SDK call)
  await loadRoomState(newUUID);
});
```
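
Because the handler is asynchronous, two quick room changes can finish out of order and leave the previous room's state on screen. One way to guard against this is a "latest request wins" counter. This is a minimal sketch, assuming loading and applying state are separate steps; `createRoomLoader`, `applyState`, and the fake loader are hypothetical.

```javascript
// Hypothetical helper: applies state only for the most recent room entry.
// Assumption: loadRoomState resolves to the state, and applyState renders it.
function createRoomLoader(loadRoomState, applyState) {
  let latestRequest = 0;

  return async function enterRoom(roomUUID) {
    const request = ++latestRequest;
    const state = await loadRoomState(roomUUID);

    // A newer room change started while this load was pending, so discard the result
    if (request !== latestRequest) return false;

    applyState(roomUUID, state);
    return true;
  };
}

// Fake loader: room-a responds more slowly than room-b
const delays = { 'room-a': 50, 'room-b': 10 };
const fakeLoad = (uuid) =>
  new Promise((resolve) => setTimeout(() => resolve({ notes: uuid }), delays[uuid]));

const applied = [];
const enterRoom = createRoomLoader(fakeLoad, (uuid) => applied.push(uuid));

// Simulate moving to room-a and then immediately to room-b
const done = Promise.all([enterRoom('room-a'), enterRoom('room-b')]).then((results) => {
  console.log(applied); // [ 'room-b' ]
  return results;
});
```

In the listener, you would call `enterRoom(newUUID)` in place of the direct load.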

## Cross-Room State Sync

Use your backend to sync state across rooms. The `parentUUID` links every breakout room to the main meeting, so it works as the key that groups rooms together.

```javascript
// Frontend: Register with backend on room entry
async function registerRoom() {
  const { meetingUUID } = await zoomSdk.getMeetingUUID();
  const context = await zoomSdk.getMeetingContext();

  await fetch('/api/room/register', {
    method: 'POST',
    headers: { 'Content-Type': 'application/json' },
    body: JSON.stringify({
      roomUUID: meetingUUID,
      parentUUID: context.parentUUID || meetingUUID,
      // parentUUID is null in main room, set in breakout rooms
    })
  });
}

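// Backend: Aggregate state across all rooms
// (app is your Express app; db stands in for your data store)
// Meeting UUIDs can contain '/', so clients should encodeURIComponent() the path segment
app.get('/api/meeting/:parentUUID/state', async (req, res) => {
  const rooms = await db.find({ parentUUID: req.params.parentUUID });
  const aggregated = rooms.reduce((acc, room) => {
    // Shallow merge: if two rooms set the same key, the later room wins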
    return { ...acc, ...room.state };
  }, {});
  res.json(aggregated);
});
```
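
The merge above flattens all rooms into one object, so rooms that write the same key overwrite each other. If you need every room's value, one option is to nest state under the room UUID. This sketch swaps the database for an in-memory `Map`; the function names and sample data are hypothetical.

```javascript
// Assumption: an in-memory Map stands in for the database
const roomRecords = new Map(); // roomUUID -> { parentUUID, state }

// Hypothetical logic behind POST /api/room/register; repeat calls keep existing state
function registerRoomRecord({ roomUUID, parentUUID }) {
  if (!roomRecords.has(roomUUID)) {
    roomRecords.set(roomUUID, { parentUUID, state: {} });
  }
}

// Hypothetical helper: shallow-merge changes into a single room's state
function updateRoomState(roomUUID, changes) {
  const room = roomRecords.get(roomUUID);
  if (!room) throw new Error(`Unknown room: ${roomUUID}`);
  room.state = { ...room.state, ...changes };
}

// Hypothetical helper: collect one meeting's state, keyed by room
function stateByRoom(parentUUID) {
  const result = {};
  for (const [roomUUID, room] of roomRecords) {
    if (room.parentUUID === parentUUID) result[roomUUID] = room.state;
  }
  return result;
}

registerRoomRecord({ roomUUID: 'room-a', parentUUID: 'main-1' });
registerRoomRecord({ roomUUID: 'room-b', parentUUID: 'main-1' });
updateRoomState('room-a', { notes: 'A' });
updateRoomState('room-b', { notes: 'B' });

console.log(JSON.stringify(stateByRoom('main-1')));
// {"room-a":{"notes":"A"},"room-b":{"notes":"B"}}
```

Registration is idempotent here because several participants in the same room may each register it.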

## Managing Breakout Rooms via REST API

Create and manage breakout rooms from your backend using the Zoom REST API:

```javascript
// Create breakout rooms (requires meeting:write scope)
const response = await axios.post(
  `https://api.zoom.us/v2/meetings/${meetingId}/batch_registrants`,
  {
    rooms: [
      { name: 'Room 1', participants: ['user1@example.com'] },
      { name: 'Room 2', participants: ['user2@example.com'] }
    ]
  },
  { headers: { 'Authorization': `Bearer ${accessToken}` } }
);
```
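
The `rooms` array above is hard-coded. As a minimal sketch, you could build the same `{ name, participants }` shape from a participant list using round-robin assignment. `assignRooms` and the round-robin strategy are assumptions for illustration, not part of the Zoom API.

```javascript
// Hypothetical helper: spreads emails across rooms in round-robin order
function assignRooms(emails, roomCount) {
  if (!Number.isInteger(roomCount) || roomCount < 1) {
    throw new RangeError('roomCount must be a positive integer');
  }

  const rooms = Array.from({ length: roomCount }, (_, i) => ({
    name: `Room ${i + 1}`,
    participants: []
  }));

  // Participant i goes to room i mod roomCount, so room sizes differ by at most one
  emails.forEach((email, i) => rooms[i % roomCount].participants.push(email));
  return rooms;
}

const rooms = assignRooms(
  ['user1@example.com', 'user2@example.com', 'user3@example.com'],
  2
);

console.log(rooms.map((room) => room.participants.length)); // [ 2, 1 ]
```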

## Pattern: Room-Specific vs Global State

Key room-specific state by the current room's UUID and global state by the main meeting's UUID:

```javascript
const { meetingUUID } = await zoomSdk.getMeetingUUID();
const context = await zoomSdk.getMeetingContext();
const parentUUID = context.parentUUID || meetingUUID;

// Room-specific state (e.g., room discussion notes)
const roomState = await loadState(`room:${meetingUUID}`);

// Global state (e.g., meeting agenda visible in all rooms)
const globalState = await loadState(`meeting:${parentUUID}`);
```
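
The sketch below shows what the two key prefixes give you: rooms of the same meeting share the `meeting:` entry but not each other's `room:` entries. It assumes an in-memory `Map` in place of a backend; `stateKeys`, `saveState`, and this `loadState` are hypothetical.

```javascript
// Assumption: an in-memory Map stands in for backend storage
const store = new Map();
const saveState = (key, value) => store.set(key, value);
const loadState = (key) => store.get(key) ?? null;

// Hypothetical helper: derives both storage keys from the room's IDs
function stateKeys({ meetingUUID, parentUUID }) {
  return {
    room: `room:${meetingUUID}`,
    global: `meeting:${parentUUID || meetingUUID}`
  };
}

// Placeholder UUIDs: one main room and two breakout rooms
const mainKeys = stateKeys({ meetingUUID: 'main-1' });
const roomAKeys = stateKeys({ meetingUUID: 'room-a', parentUUID: 'main-1' });
const roomBKeys = stateKeys({ meetingUUID: 'room-b', parentUUID: 'main-1' });

saveState(mainKeys.global, 'agenda');
saveState(roomAKeys.room, 'notes from A');

console.log(loadState(roomBKeys.global)); // agenda
console.log(loadState(roomBKeys.room));   // null
```

The prefixes also keep the main room's own state (`room:main-1`) separate from the global state (`meeting:main-1`), even though both use the same UUID.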

## Resources

- **Breakout rooms docs**: https://developers.zoom.us/docs/zoom-apps/guides/breakout-rooms/
