# Collaborate Mode

Real-time shared app state across all meeting participants.

## Overview

Collaborate mode lets participants use the same app at the same time, like Google Docs for Zoom Apps. When one user makes a change, all participants see it in real time, provided the app synchronizes its state (see State Synchronization Patterns).

## Starting Collaborate Mode

```javascript
import zoomSdk from '@zoom/appssdk';

await zoomSdk.config({
  capabilities: [
    'startCollaborate', 'onCollaborateChange',
    'connect', 'postMessage', 'onConnect', 'onMessage',
    'getMeetingUUID'
  ],
  version: '0.16'
});

// Host starts collaborate mode
await zoomSdk.startCollaborate({
  shareScreen: true  // Also share the app screen
});

// Listen for collaborate state changes
zoomSdk.addEventListener('onCollaborateChange', (event) => {
  console.log('Collaborate state changed:', event);
});
```

## State Synchronization Patterns

### Pattern 1: Server Relay (Socket.io)

Best for apps with a backend. The server holds the source of truth and relays each change to the room.

```javascript
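// Frontend (assumes zoomSdk.config() has already run)
import zoomSdk from '@zoom/appssdk';
import { io } from 'socket.io-client';

const socket = io('https://your-server.com');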
const meetingUUID = await zoomSdk.getMeetingUUID();

socket.emit('join-room', { roomId: meetingUUID.meetingUUID });

// Send state changes
function updateState(key, value) {
  socket.emit('state-update', { key, value });
}

// Receive state changes (applyStateChange is defined by your app)
socket.on('state-update', ({ key, value }) => {
  applyStateChange(key, value);
});
```
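
The frontend needs a matching server. A minimal sketch, assuming `io` is a Socket.io `Server` instance and in-memory state is acceptable; `registerRelay` is a hypothetical name. It reuses the `join-room` and `state-update` events from the frontend.

```javascript
// Hypothetical helper; assumes `io` is a Socket.io Server instance
function registerRelay(io) {
  const rooms = new Map(); // roomId -> Map of key -> value (in memory only)

  io.on('connection', (socket) => {
    let roomId = null;

    socket.on('join-room', (msg) => {
      roomId = msg.roomId;
      socket.join(roomId);
      if (!rooms.has(roomId)) rooms.set(roomId, new Map());

      // Replay current state so late joiners catch up
      for (const [key, value] of rooms.get(roomId)) {
        socket.emit('state-update', { key, value });
      }
    });

    socket.on('state-update', ({ key, value }) => {
      if (roomId === null) return; // Ignore updates sent before joining
      rooms.get(roomId).set(key, value);
      // Broadcast to the whole room, including the sender
      io.to(roomId).emit('state-update', { key, value });
    });
  });

  return rooms;
}
```

The broadcast includes the sender because `updateState()` does not apply changes locally: every client renders what the server confirmed. This sketch trusts the client-supplied `roomId` and never evicts rooms, so add authentication and cleanup before shipping.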

### Pattern 2: SDK Message Passing

No server needed. Direct peer messaging via `connect()` + `postMessage()`.

```javascript
// All participants connect
await zoomSdk.connect();

zoomSdk.addEventListener('onConnect', () => {
  console.log('Connected to other instances');
});

// Send state to all connected instances
async function broadcastState(state) {
  await zoomSdk.postMessage({
    payload: JSON.stringify({ type: 'state-sync', data: state })
  });
}

// Receive state from other instances
zoomSdk.addEventListener('onMessage', (event) => {
  const message = JSON.parse(event.payload);
  if (message.type === 'state-sync') {
    applyState(message.data);
  }
});
```
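
With no server holding state, an instance that connects late sees nothing until the next broadcast. One way to close that gap is to ask for the current state on connect. A minimal sketch; `createStateSync`, its `send` and `apply` parameters, and the `state-request` message type are hypothetical.

```javascript
// Hypothetical helper: `send` transmits a string, `apply` updates the UI
function createStateSync(send, apply) {
  let state; // undefined until published or received
  const sendState = () => send(JSON.stringify({ type: 'state-sync', data: state }));

  return {
    publish(next) {
      state = next;
      sendState();
    },
    requestState() {
      // 'state-request' is a hypothetical app-level message type
      send(JSON.stringify({ type: 'state-request' }));
    },
    receive(raw) {
      let message;
      try {
        message = JSON.parse(raw);
      } catch {
        return; // Drop payloads that are not valid JSON
      }
      if (message?.type === 'state-sync') {
        state = message.data;
        apply(state);
      } else if (message?.type === 'state-request' && state !== undefined) {
        sendState(); // Answer only if there is state to share
      }
    }
  };
}
```

Use `(payload) => zoomSdk.postMessage({ payload })` as `send`, call `requestState()` from the `onConnect` listener, and call `receive(event.payload)` from the `onMessage` listener.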

### Pattern 3: CRDT (Y.js)

Best for collaborative editing (text, whiteboards). Concurrent edits merge automatically, and all peers converge on the same state.

```javascript
import zoomSdk from '@zoom/appssdk';
import * as Y from 'yjs';
import { WebrtcProvider } from 'y-webrtc';

// Use meeting UUID as room name (assumes zoomSdk.config() has already run)
const meetingUUID = await zoomSdk.getMeetingUUID();

const ydoc = new Y.Doc();
const provider = new WebrtcProvider(meetingUUID.meetingUUID, ydoc, {
  signaling: ['wss://your-signaling-server.com']
});

// Shared state automatically syncs via CRDT
const sharedMap = ydoc.getMap('app-state');

// Observe changes (register before writing so the first update is seen)
sharedMap.observe((event) => {
  event.keysChanged.forEach((key) => {
    console.log(`${key} changed to:`, sharedMap.get(key));
  });
});

// Update state (syncs to all peers; concurrent writes to one key keep a single value)
sharedMap.set('counter', (sharedMap.get('counter') || 0) + 1);
```

**Note:** The texteditor sample app uses public Y.js signaling servers. For production, host your own signaling server.
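
The `counter` update in the Y.js example reads and then overwrites one key, so two peers incrementing at the same time converge on a single write and one increment is lost. A grow-only counter avoids this: each peer writes only its own key and the total is the sum. A minimal sketch, assuming a map dedicated to the counter; the helper names and peer IDs are hypothetical, and a native `Map` stands in for `Y.Map`.

```javascript
// Hypothetical helper: each peer only ever writes its own key
function incrementTally(tallies, peerId) {
  tallies.set(peerId, (tallies.get(peerId) || 0) + 1);
}

// Hypothetical helper: the counter value is the sum of all per-peer tallies
function readTotal(tallies) {
  let total = 0;
  for (const tally of tallies.values()) total += tally;
  return total;
}

// A native Map stands in for a Y.Map; the peer IDs are hypothetical
const tallies = new Map();
incrementTally(tallies, 'peer-a');
incrementTally(tallies, 'peer-a');
incrementTally(tallies, 'peer-b');
console.log(readTotal(tallies)); // 3
```

With Y.js, pass `ydoc.getMap('counter')` as the map and `String(ydoc.clientID)` as the peer ID.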

## Example: Shared Counter

```javascript
import zoomSdk from '@zoom/appssdk';

let count = 0;

async function init() {
  await zoomSdk.config({
    capabilities: ['connect', 'postMessage', 'onConnect', 'onMessage'],
    version: '0.16'
  });

  await zoomSdk.connect();

  zoomSdk.addEventListener('onMessage', (event) => {
    const msg = JSON.parse(event.payload);
    if (msg.type === 'count-update') {
      count = msg.count;
      render();
    }
  });

  render();
}

async function increment() {
  count++;
  render();
  await zoomSdk.postMessage({
    payload: JSON.stringify({ type: 'count-update', count })
  });
}

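function render() {
  document.getElementById('counter').textContent = count;
}

// Assumes the page has a #counter element and a hypothetical #increment button
init()
  .then(() => {
    document.getElementById('increment').addEventListener('click', increment);
  })
  .catch(console.error);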
```
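
Because this example sends the absolute `count`, two instances that both increment from 0 each send 1 and end at 1 instead of 2. Sending the change instead of the total avoids that, since additions give the same result in any order. A minimal sketch, assuming each message is delivered exactly once and is not echoed to its sender; `reduceCount` and the `count-delta` type are hypothetical.

```javascript
// Hypothetical reducer for a hypothetical 'count-delta' message
function reduceCount(count, msg) {
  return msg.type === 'count-delta' ? count + msg.delta : count;
}

const click = { type: 'count-delta', delta: 1 };

// Both instances increment locally at the same time
let countA = reduceCount(0, click);
let countB = reduceCount(0, click);

// Each then receives the other's delta (assumed: exactly once, no echo)
countA = reduceCount(countA, click);
countB = reduceCount(countB, click);

console.log(countA, countB); // 2 2
```

The trade-off: an instance that connects late has missed earlier deltas and needs the current total once before applying new ones.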

## Meeting UUID as Room Identifier

Use `getMeetingUUID()` to get a unique room ID for state synchronization:

```javascript
const { meetingUUID } = await zoomSdk.getMeetingUUID();
// Use as Socket.io room, Y.js document name, Redis key, etc.
```

This UUID is unique per meeting instance and consistent across all participants.
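
Meeting UUIDs can contain characters such as `/`, `+`, and `=`, so it helps to encode them before using them in a URL path or storage key. A minimal sketch; `toRoomKey`, the `my-app` prefix, and the sample UUID are hypothetical.

```javascript
// Hypothetical helper: prefix the key per app and percent-encode the UUID
function toRoomKey(prefix, meetingUUID) {
  return `${prefix}:${encodeURIComponent(meetingUUID)}`;
}

// Hypothetical prefix and UUID, for illustration only
console.log(toRoomKey('my-app', 'ab/c+d==')); // my-app:ab%2Fc%2Bd%3D%3D
```

Every client must build the key the same way, or participants end up in different rooms.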

## Resources

- **Collaborate docs**: https://developers.zoom.us/docs/zoom-apps/guides/collaborate-mode/
- **Sample app**: https://github.com/zoom/zoomapps-texteditor-vuejs
