# Guest Mode

Handle meeting participants who aren't signed in to Zoom or haven't authorized your app.

## Overview

When a meeting has external guests (non-Zoom users or users who haven't installed your app), they enter your app in an unauthenticated state. Guest mode lets you progressively request authorization.

## Three Authorization States

```
Unauthenticated ──> Authenticated ──> Authorized
     │                     │                │
     │                     │                │
  No Zoom identity    Has Zoom identity    Has OAuth tokens
  External guest      Zoom user, no app    Full app access
  Limited UI          Can promptAuthorize  All APIs available
```

| State | Who | `getUserContext` Returns | API Access |
|-------|-----|--------------------------|------------|
| **Unauthenticated** | External guests, no Zoom account | Minimal (no user ID) | Very limited |
| **Authenticated** | Zoom users who haven't authorized your app | Name, role (no personal data) | Read-only context |
| **Authorized** | Users who authorized your app | Full user data | All APIs |
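
Because each state grants more access than the one before it, you can treat the states as ranks and gate features on a minimum rank. A minimal sketch, where `hasAccess` and the feature names are hypothetical app-level names rather than SDK APIs:

```javascript
// Higher rank means more access, following the order of the three states
const STATUS_RANK = { unauthenticated: 0, authenticated: 1, authorized: 2 };

// Hypothetical features mapped to the minimum state they require
const FEATURE_MIN_STATUS = {
  viewContent: 'unauthenticated',
  showNameAndRole: 'authenticated',
  editContent: 'authorized'
};

function hasAccess(status, feature) {
  const required = FEATURE_MIN_STATUS[feature];
  if (required === undefined) return false; // Deny features that aren't listed

  // Treat an unrecognized status as the lowest rank
  return (STATUS_RANK[status] ?? 0) >= STATUS_RANK[required];
}
```

This check only controls what the UI offers. Your backend should still verify the user's tokens before serving protected data.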

## Detecting State

```javascript
import zoomSdk from '@zoom/appssdk';

await zoomSdk.config({
  capabilities: ['getUserContext', 'authorize', 'promptAuthorize', 'onAuthorized'],
  version: '0.16'
});

const user = await zoomSdk.getUserContext();

if (user.status === 'authorized') {
  showFullApp();
} else if (user.status === 'authenticated') {
  showLimitedApp();
  showAuthorizeButton();
} else {
  showGuestView();
  showAuthorizeButton();
}
```
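
If `getUserContext` rejects or returns a status you don't recognize, falling back to the least privileged state keeps the app usable without over-granting access. A minimal sketch, where `detectStatus` is a hypothetical helper and `sdk` is an already configured `zoomSdk` instance:

```javascript
// Statuses that unlock more than the guest view
const ELEVATED_STATUSES = new Set(['authenticated', 'authorized']);

// Hypothetical helper: always resolves to one of the three states
async function detectStatus(sdk) {
  try {
    const { status } = await sdk.getUserContext();
    return ELEVATED_STATUSES.has(status) ? status : 'unauthenticated';
  } catch (e) {
    // Fall back to the least privileged state if the call fails
    console.warn('getUserContext failed, using guest view:', e);
    return 'unauthenticated';
  }
}
```

Call it as `const status = await detectStatus(zoomSdk)` and branch on `status` instead of `user.status`.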

## Prompting Authorization

```javascript
// Show a button that triggers authorization
document.getElementById('authorize-btn').addEventListener('click', async () => {
  try {
    await zoomSdk.promptAuthorize();
  } catch (e) {
    console.error('Authorization prompt failed:', e);
  }
});

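// Listen for successful authorization
zoomSdk.addEventListener('onAuthorized', async (event) => {
  const { code, state } = event;

  try {
    // Exchange the code for tokens on your backend
    const response = await fetch('/api/auth/token', {
      method: 'POST',
      headers: { 'Content-Type': 'application/json' },
      body: JSON.stringify({ code, state })
    });

    // fetch() doesn't reject on HTTP error statuses, so check explicitly
    if (!response.ok) throw new Error(`HTTP ${response.status}`);

    // Upgrade the UI only after the exchange succeeds
    showFullApp();
  } catch (e) {
    console.error('Token exchange failed:', e);
  }
});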
```
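
The backend side of `/api/auth/token` might look like this minimal sketch of a standard OAuth 2.0 authorization code exchange. It assumes Node.js 18+ (global `fetch`), HTTP Basic client authentication, and that your server stored a `state` value (and a PKCE verifier, if you use one) in the session when the flow started. `exchangeCode`, the `session` fields, and the `config` fields are hypothetical names; take the token URL and required parameters from the Zoom OAuth docs.

```javascript
// Hypothetical handler logic for POST /api/auth/token
async function exchangeCode({ code, state }, session, config, fetchFn = fetch) {
  // Reject requests whose state doesn't match the stored value (CSRF protection)
  if (!code || !session.oauthState || state !== session.oauthState) {
    throw new Error('Invalid authorization state');
  }
  delete session.oauthState; // Accept each state value only once

  const params = new URLSearchParams({
    grant_type: 'authorization_code',
    code,
    redirect_uri: config.redirectUri
  });
  // Assumption: codeVerifier is only present when the flow used PKCE
  if (session.codeVerifier) params.set('code_verifier', session.codeVerifier);

  // Assumption: the token endpoint accepts HTTP Basic client credentials
  const credentials = Buffer
    .from(`${config.clientId}:${config.clientSecret}`)
    .toString('base64');

  const response = await fetchFn(config.tokenUrl, {
    method: 'POST',
    headers: {
      Authorization: `Basic ${credentials}`,
      'Content-Type': 'application/x-www-form-urlencoded'
    },
    body: params.toString()
  });
  if (!response.ok) throw new Error(`Token exchange failed: ${response.status}`);

  // Store the tokens server-side instead of returning them to the browser
  session.tokens = await response.json();
}
```

Running the exchange on the server keeps the client secret out of the app's frontend bundle.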

## UI Pattern

```javascript
function showGuestView() {
  document.getElementById('app').innerHTML = `
    <h2>Welcome, Guest!</h2>
    <p>You're viewing this app as a guest. Authorize to unlock all features.</p>
    <div id="limited-content">
      <!-- Show read-only or minimal content -->
    </div>
    <button id="authorize-btn">Authorize App</button>
  `;
}

function showLimitedApp() {
  document.getElementById('app').innerHTML = `
    <h2>Welcome!</h2>
    <p>Authorize to unlock all features.</p>
    <div id="limited-content">
      <!-- Show more content than guest, but still limited -->
    </div>
    <button id="authorize-btn">Authorize for Full Access</button>
  `;
}

function showFullApp() {
  document.getElementById('app').innerHTML = `
    <h2>Full App Access</h2>
    <div id="full-content">
      <!-- All features available -->
    </div>
  `;
}
```
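
A participant's state can change while the app is open, for example when a guest signs in. This minimal sketch swaps views on each change. It assumes the SDK emits an `onMyUserContextChange` event (listed in your `capabilities`) and that `config` should be called again after a status change; confirm both against the SDK reference. `watchUserStatus` and `views` are hypothetical names.

```javascript
// Hypothetical helper: renders the view for the current status and re-renders on change
async function watchUserStatus(sdk, sdkConfig, views) {
  let current = null;

  async function refresh() {
    // Assumption: reconfiguring picks up the APIs allowed for the new status
    await sdk.config(sdkConfig);
    const { status } = await sdk.getUserContext();

    if (status === current) return; // Skip the re-render if nothing changed
    current = status;

    // Unknown statuses get the guest view
    const render = views[status] ?? views.unauthenticated;
    render();
  }

  // Configure and render once before subscribing
  await refresh();

  // Assumption: this event fires when the user's status changes
  sdk.addEventListener('onMyUserContextChange', () =>
    refresh().catch((e) => console.error('Status refresh failed:', e))
  );
}
```

Pass the view functions keyed by status: `{ unauthenticated: showGuestView, authenticated: showLimitedApp, authorized: showFullApp }`.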

## Host-Required Authorization

Meeting hosts can require all participants to authorize before using the app. This is configured in the Marketplace app settings under the "Guest Mode" feature.

When this setting is enabled, both unauthenticated and authenticated users see the authorization prompt immediately.
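
If a user leaves the prompt without authorizing, you may want the app to withhold its guest and limited content too. A minimal sketch, where `chooseView`, the view names, and the `requireAuthorization` flag are hypothetical; the flag stands in for whatever your app knows about the requirement and is not an SDK field:

```javascript
// Hypothetical helper: picks a view name for the current user.
// requireAuthorization is an app-supplied flag, not a value returned by the SDK.
function chooseView(status, requireAuthorization) {
  if (status === 'authorized') return 'full';

  // Everyone else sees only the authorize button when authorization is required
  if (requireAuthorization) return 'locked';

  return status === 'authenticated' ? 'limited' : 'guest';
}
```

Keeping an authorize button in the `locked` view gives users a way to call `promptAuthorize` again.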

## Resources

- **Guest mode docs**: https://developers.zoom.us/docs/zoom-apps/guides/guest-mode/
- **Sample app**: https://github.com/zoom/zoomapps-advancedsample-react (includes guest mode)
