# In-Client OAuth with PKCE

Authorize users without leaving the Zoom client. Best UX for returning users.

## Why In-Client OAuth?

| Approach | UX | When to Use |
|----------|----|-------------|
| **Web redirect** | Opens browser, redirects back | Initial install from Marketplace |
| **In-Client** | Popup inside Zoom, no redirect | Subsequent authorizations, best UX |

## Flow

```
Frontend                          Backend                         Zoom
────────                          ────────                        ────
GET /api/auth/challenge    -->
                           <--    { codeChallenge, state }
                                  (stores code_verifier in session)

zoomSdk.authorize({        -->                               -->  Shows "Authorize" popup
  codeChallenge, state                                            to user
})

onAuthorized fires         <--                               <--  User clicks "Allow"
{ code, state }

POST /api/auth/token       -->
{ code, state }                   Validates state
                                  Exchanges code + verifier
                                  for access_token
                           <--    { success: true }
```

## Frontend Implementation

```javascript
import zoomSdk from '@zoom/appssdk';

/**
 * Configures the SDK, then either shows the app (session already authorized)
 * or starts the in-client OAuth flow.
 *
 * @returns {Promise<void>}
 */
async function init() {
  await zoomSdk.config({
    capabilities: ['authorize', 'onAuthorized', 'getUserContext'],
    version: '0.16'
  });

  // Check if already authorized
  try {
    const response = await fetch('/api/auth/status');
    if (response.ok) {
      const { authorized } = await response.json();
      if (authorized) {
        showApp();
        return;
      }
    }
  } catch (error) {
    // Best effort: fall through to the authorization flow, but leave a trace
    console.warn('Authorization status check failed:', error);
  }

  // Set up authorization listener BEFORE calling authorize
  zoomSdk.addEventListener('onAuthorized', async (event) => {
    const { code, state } = event;

    let response;
    try {
      response = await fetch('/api/auth/token', {
        method: 'POST',
        headers: { 'Content-Type': 'application/json' },
        body: JSON.stringify({ code, state })
      });
    } catch (error) {
      // init() does not await this handler, so a rejection must be handled here
      console.error('Token request failed:', error);
      showError('Authorization failed');
      return;
    }

    if (response.ok) {
      showApp();
    } else {
      showError('Authorization failed');
    }
  });

  // Get challenge and start authorization
  const challengeResponse = await fetch('/api/auth/challenge');
  if (!challengeResponse.ok) {
    // Without a challenge and state there is nothing valid to pass to authorize()
    showError('Authorization failed');
    return;
  }
  const { codeChallenge, state } = await challengeResponse.json();

  await zoomSdk.authorize({ codeChallenge, state });
}
```

## Backend Implementation

```javascript
const crypto = require('crypto');
const express = require('express');
const axios = require('axios');
const router = express.Router();

// Issue a PKCE challenge and state; only the hash of the verifier is sent to the client
router.get('/api/auth/challenge', (req, res) => {
  const randomHex = (byteLength) => crypto.randomBytes(byteLength).toString('hex');

  const codeVerifier = randomHex(32);
  const state = randomHex(16);

  const hash = crypto.createHash('sha256');
  hash.update(codeVerifier);
  const codeChallenge = hash.digest('base64url');

  // Keep the verifier and state in the session for the later token exchange
  Object.assign(req.session, { codeVerifier, state });

  res.json({ codeChallenge, state });
});

// Exchange authorization code for tokens.
// Responds 403 on a missing/mismatched state, 400 on a missing code,
// 500 if the exchange fails, and { success: true } otherwise.
router.post('/api/auth/token', async (req, res) => {
  const { code, state } = req.body ?? {};
  const expectedState = req.session.state;

  // Validate state (CSRF protection). The session must actually hold a state;
  // otherwise a request that omits it would compare undefined to undefined and pass.
  if (!expectedState || state !== expectedState) {
    return res.status(403).json({ error: 'Invalid state' });
  }

  if (!code) {
    return res.status(400).json({ error: 'Missing authorization code' });
  }

  try {
    const credentials = Buffer.from(
      `${process.env.ZOOM_APP_CLIENT_ID}:${process.env.ZOOM_APP_CLIENT_SECRET}`
    ).toString('base64');

    const tokenResponse = await axios.post('https://zoom.us/oauth/token', null, {
      params: {
        grant_type: 'authorization_code',
        code,
        redirect_uri: process.env.ZOOM_APP_REDIRECT_URI,
        code_verifier: req.session.codeVerifier
      },
      headers: {
        'Authorization': `Basic ${credentials}`
      }
    });

    // Store tokens securely (session, Redis, or database).
    // expires_in is scaled by 1000 so expires_at is comparable with Date.now().
    req.session.tokens = {
      access_token: tokenResponse.data.access_token,
      refresh_token: tokenResponse.data.refresh_token,
      expires_at: Date.now() + (tokenResponse.data.expires_in * 1000)
    };

    // Clean up PKCE data so the same state cannot be reused
    delete req.session.codeVerifier;
    delete req.session.state;

    res.json({ success: true });
  } catch (error) {
    console.error('Token exchange failed:', error.response?.data || error.message);
    res.status(500).json({ error: 'Token exchange failed' });
  }
});

// Check authorization status: true only when the session holds unexpired tokens
router.get('/api/auth/status', (req, res) => {
  const { tokens } = req.session;
  // Coerce to a boolean: an undefined value would be dropped from the JSON response
  const authorized = Boolean(tokens && tokens.expires_at > Date.now());
  res.json({ authorized });
});

// Trade the session's refresh token for a new token set, save it on the
// session, and return it. Request errors propagate to the caller.
async function refreshTokens(req) {
  const params = {
    grant_type: 'refresh_token',
    refresh_token: req.session.tokens.refresh_token
  };

  const clientPair = `${process.env.ZOOM_APP_CLIENT_ID}:${process.env.ZOOM_APP_CLIENT_SECRET}`;
  const headers = {
    'Authorization': 'Basic ' + Buffer.from(clientPair).toString('base64')
  };

  const { data } = await axios.post('https://zoom.us/oauth/token', null, { params, headers });

  // Overwrite both tokens with the values from the response
  const { access_token, refresh_token, expires_in } = data;
  req.session.tokens = {
    access_token,
    refresh_token,
    expires_at: Date.now() + expires_in * 1000
  };

  return req.session.tokens;
}

// Only the router is exported; refreshTokens is not visible outside this module.
// NOTE(review): the routes read req.session and req.body, so the host app presumably
// mounts session and JSON body-parsing middleware first — confirm.
module.exports = router;
```

## Re-Authorization with promptAuthorize

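For guest mode users who need to upgrade their authorization, call `promptAuthorize`. Add `'promptAuthorize'` to the `capabilities` array passed to `zoomSdk.config()` first: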

```javascript
// Same onAuthorized listener fires. Register it BEFORE prompting so the event
// is not missed (skip this if the listener is already registered).
zoomSdk.addEventListener('onAuthorized', async (event) => {
  // Handle same as initial authorization
});

// Use when user needs to grant additional permissions
await zoomSdk.promptAuthorize();
```

## Token Refresh Pattern

```javascript
// Middleware to auto-refresh expired or soon-to-expire tokens.
// Responds 401 when the session has no tokens or the refresh fails;
// otherwise calls next().
async function ensureAuthorized(req, res, next) {
  if (!req.session.tokens) {
    return res.status(401).json({ error: 'Not authorized' });
  }

  // Refresh if expiring within 5 minutes
  const refreshWindowMs = 5 * 60 * 1000;
  if (req.session.tokens.expires_at < Date.now() + refreshWindowMs) {
    try {
      await refreshTokens(req);
    } catch (error) {
      // Log the cause server-side; the client only gets a generic message
      console.error('Token refresh failed:', error.response?.data || error.message);
      return res.status(401).json({ error: 'Token refresh failed' });
    }
  }

  next();
}
```

## Resources

- **Auth guide**: https://developers.zoom.us/docs/zoom-apps/authentication/
- **OAuth reference**: [../references/oauth.md](../references/oauth.md)
