# Layers API - Camera Mode

Overlay graphics on the user's own camera feed. Create virtual camera effects, branded frames, and interactive overlays.

## Overview

Camera mode overlays your content on the user's camera video. Unlike immersive mode, which controls the entire meeting view, camera mode affects only the individual user's camera feed. Other participants see the overlay as part of that user's video.

## Quick Start

```javascript
import zoomSdk from '@zoom/appssdk';

const config = await zoomSdk.config({
  capabilities: [
    'getRunningContext',
    'runRenderingContext', 'closeRenderingContext',
    'drawParticipant', 'clearParticipant',
    'drawImage', 'clearImage',
    'drawWebView', 'clearWebView',
    'postMessage', 'onMessage',
    'onRenderedAppOpened'
  ],
  version: '0.16'
});

// renderTarget = virtual camera frame size (default: 1280x720)
const rtWidth = config.media?.renderTarget?.width || 1280;
const rtHeight = config.media?.renderTarget?.height || 720;

// Start camera mode
await zoomSdk.runRenderingContext({ view: 'camera' });

// Wait for CEF to initialize
zoomSdk.addEventListener('onRenderedAppOpened', async () => {
  // Draw self video as background
  await zoomSdk.drawParticipant({
    participantUUID: myUUID,
    x: 0, y: 0,
    width: rtWidth, height: rtHeight,
    zIndex: 1,
    cameraModeMirroring: true  // v5.13.5+ — mirror for self-view
  });

  // Add a branded frame overlay
  const frame = await createBrandedFrame(rtWidth, rtHeight);
  const imageData = frame.getContext('2d').getImageData(0, 0, rtWidth, rtHeight);
  await zoomSdk.drawImage({
    imageData,
    x: 0, y: 0,
    zIndex: 2
  });

  // Or draw webview overlay (your app's home URL rendered off-screen)
  await zoomSdk.drawWebView({
    x: 0, y: 0,
    width: rtWidth, height: rtHeight,
    zIndex: 3
  });
});
```

## CEF Race Condition (Critical)

Camera mode uses CEF (Chromium Embedded Framework) which takes time to initialize. Drawing too early will fail silently.

**Solution: Retry with backoff**

```javascript
async function drawWithRetry(drawFn, maxRetries = 5) {
  for (let i = 0; i < maxRetries; i++) {
    try {
      await drawFn();
      return; // Success
    } catch (error) {
      if (i === maxRetries - 1) throw error;
      // Exponential backoff: 200ms, 400ms, 800ms, 1600ms, 3200ms
      await new Promise(r => setTimeout(r, 200 * Math.pow(2, i)));
    }
  }
}

// Usage
await zoomSdk.runRenderingContext({ view: 'camera' });

await drawWithRetry(async () => {
  await zoomSdk.drawImage({
    imageData: frame.toDataURL(),
    x: 0, y: 0, width: 1280, height: 720, zIndex: 1
  });
});
```
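
To wait for CEF before the first draw, the ready event can be wrapped in a promise. This is a minimal sketch: the `startCameraMode` helper, its `sdk` parameter (pass `zoomSdk`), and the 10-second timeout are illustrative assumptions, not part of the SDK.

```javascript
// Hypothetical helper: resolves when CEF reports ready, rejects on error or timeout.
function startCameraMode(sdk, timeoutMs = 10000) { // timeout value is an assumption
  return new Promise((resolve, reject) => {
    const timer = setTimeout(
      () => reject(new Error('Timed out waiting for onRenderedAppOpened')),
      timeoutMs
    );

    // Subscribe first so an event fired right after startup is not missed
    sdk.addEventListener('onRenderedAppOpened', () => {
      clearTimeout(timer);
      resolve();
    });

    sdk.runRenderingContext({ view: 'camera' }).catch((error) => {
      clearTimeout(timer);
      reject(error);
    });
  });
}
```

Call `await startCameraMode(zoomSdk)` in place of the bare `runRenderingContext` call, then draw through `drawWithRetry`. The timeout turns a missing event into an error you can report instead of an indefinite wait.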

## Example: Branded Camera Frame

```javascript
async function createBrandedFrame() {
  const canvas = document.createElement('canvas');
  canvas.width = 1280;
  canvas.height = 720;
  const ctx = canvas.getContext('2d');

  // Transparent center (camera shows through)
  ctx.clearRect(0, 0, 1280, 720);

  // Bottom bar with company branding
  ctx.fillStyle = 'rgba(0, 0, 0, 0.7)';
  ctx.fillRect(0, 660, 1280, 60);

  // Company name
  ctx.fillStyle = 'white';
  ctx.font = 'bold 20px sans-serif';
  ctx.fillText('Acme Corp', 20, 695);

  // Border frame
  ctx.strokeStyle = '#2d8cff';
  ctx.lineWidth = 4;
  ctx.strokeRect(2, 2, 1276, 716);

  return canvas;
}
```

## Example: Name Tag Overlay

```javascript
async function drawNameTag(name, title) {
  const canvas = document.createElement('canvas');
  canvas.width = 300;
  canvas.height = 80;
  const ctx = canvas.getContext('2d');

  // Background
  ctx.fillStyle = 'rgba(45, 140, 255, 0.85)';
  ctx.beginPath();
  ctx.roundRect(0, 0, 300, 80, 12);
  ctx.fill();

  // Name
  ctx.fillStyle = 'white';
  ctx.font = 'bold 22px sans-serif';
  ctx.fillText(name, 16, 32);

  // Title
  ctx.font = '16px sans-serif';
  ctx.fillStyle = 'rgba(255, 255, 255, 0.8)';
  ctx.fillText(title, 16, 58);

  await zoomSdk.drawImage({
    imageData: canvas.toDataURL(),
    x: 20, y: 620,
    width: 300, height: 80,
    zIndex: 2
  });
}
```
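
The position `x: 20, y: 620` only lands in the bottom-left corner when the `renderTarget` is 1280x720. One way to derive it from the actual frame size is sketched here; `cornerPosition`, its corner names, and the 20px default margin are assumptions made for illustration.

```javascript
// Hypothetical helper: top-left pixel for an overlay pinned to a frame corner.
// corner is 'top-left', 'top-right', 'bottom-left', or 'bottom-right' (assumed names).
function cornerPosition(corner, target, overlay, margin = 20) {
  const [vertical, horizontal] = corner.split('-');
  const x = horizontal === 'right' ? target.width - overlay.width - margin : margin;
  const y = vertical === 'bottom' ? target.height - overlay.height - margin : margin;
  // Clamp so an oversized overlay does not start at a negative coordinate
  return { x: Math.max(0, x), y: Math.max(0, y) };
}

const tagPosition = cornerPosition(
  'bottom-left',
  { width: 1280, height: 720 },
  { width: 300, height: 80 }
);
// tagPosition is { x: 20, y: 620 }
```

Pass `{ width: rtWidth, height: rtHeight }` as the target and spread the result into the `drawImage` options.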

## Exiting Camera Mode

```javascript
await zoomSdk.closeRenderingContext();
```
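
If drawing fails partway through setup, the user may be left in camera mode with an incomplete overlay. A minimal sketch that pairs opening with closing, where `openCameraOverlay`, `sdk` (pass `zoomSdk`), and `draw` are hypothetical names:

```javascript
// Hypothetical helper: starts camera mode, runs draw(), and returns a close function.
// Assumes draw() handles the CEF delay itself (for example via drawWithRetry).
async function openCameraOverlay(sdk, draw) {
  let closed = false;
  const close = async () => {
    if (closed) return; // repeated calls are ignored
    closed = true;
    await sdk.closeRenderingContext();
  };

  await sdk.runRenderingContext({ view: 'camera' });
  try {
    await draw();
  } catch (error) {
    // Exit camera mode, but surface the draw error rather than a close error
    await close().catch(() => {});
    throw error;
  }
  return close;
}
```

Wire the returned function to a stop button; the `closed` flag keeps a double click from calling `closeRenderingContext` twice.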

## drawWebView in Camera Mode

The webview renders your app's home URL off-screen. Use it for interactive overlays controlled from your sidebar app:

```javascript
// Draw webview filling entire camera frame
await zoomSdk.drawWebView({
  x: 0, y: 0,
  width: rtWidth, height: rtHeight,
  zIndex: 2
});

// Or partial overlay (bottom third)
await zoomSdk.drawWebView({
  x: 0, y: rtHeight * 0.67,
  width: rtWidth, height: rtHeight * 0.33,
  zIndex: 2
});

// Hide webview (app keeps running)
await zoomSdk.clearWebView();
```
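
Because the webview loads the same home URL as the sidebar, the app needs to decide which UI to show. A minimal sketch using `getRunningContext`; `bootByContext` and `views` are hypothetical names.

```javascript
// Hypothetical helper: picks the UI for the instance that is currently running.
async function bootByContext(sdk, views) {
  // The response is { runningContext } and camera mode reports 'inCamera'
  const { runningContext } = await sdk.getRunningContext();
  return runningContext === 'inCamera'
    ? views.overlay()   // off-screen webview drawn onto the camera feed
    : views.controls(); // sidebar UI that drives the overlay
}
```

Call it once after `zoomSdk.config()`, passing `zoomSdk` and an object with your `overlay` and `controls` render functions.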

**Communication between the sidebar and the camera mode app:**

```javascript
// Sidebar sends command to camera mode instance
zoomSdk.postMessage({ command: 'show-nametag', name: 'John' });

// Camera mode instance listens (no connect() required)
zoomSdk.addEventListener('onMessage', (event) => {
  if (event.command === 'show-nametag') {
    document.getElementById('name').textContent = event.name;
  }
});
```
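
With more than one command, a lookup table is easier to extend than a chain of `if` checks. A minimal sketch: `createMessageRouter` is a hypothetical helper.

```javascript
// Hypothetical helper: builds an onMessage listener from a command-to-handler table.
function createMessageRouter(handlers) {
  // A Map avoids matching inherited keys such as 'toString'
  const table = new Map(Object.entries(handlers));

  return (event) => {
    const handler = table.get(event.command);
    if (!handler) return false; // ignore unknown commands
    handler(event);
    return true;
  };
}
```

Register it with `zoomSdk.addEventListener('onMessage', createMessageRouter(handlers))`, where `handlers` maps `'show-nametag'` and any commands you define to functions. Ignoring unknown commands lets the sidebar send new ones without breaking the overlay.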

## Differences from Immersive Mode

| Aspect | Immersive | Camera |
|--------|-----------|--------|
| Scope | Entire meeting view | User's camera only |
| `drawParticipant` | Any participant | Self only |
| `drawWebView` | Yes | Yes |
| Who sees it | All participants | All see it on this user's feed |
| Use case | Custom layouts | Personal overlays, branding |
| Browser | Standard WebView | CEF (has init delay) |
| Coordinate space | CSS pixels | Raw pixels (renderTarget) |
| `cameraModeMirroring` | N/A | Yes (v5.13.5+) |
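
The coordinate-space difference matters when a layout is measured in CSS pixels (for example, in a sidebar preview) and then drawn in camera mode. A minimal conversion sketch, assuming the preview shows the whole frame without letterboxing or mirroring; `previewToRenderTarget` and the 640x360 preview size are hypothetical.

```javascript
// Hypothetical helper: scales a CSS-pixel rect in a preview to renderTarget pixels.
// Assumption: the preview shows the full frame, unmirrored and without letterboxing.
function previewToRenderTarget(rect, preview, target) {
  const scaleX = target.width / preview.width;
  const scaleY = target.height / preview.height;
  return {
    x: Math.round(rect.x * scaleX),
    y: Math.round(rect.y * scaleY),
    width: Math.round(rect.width * scaleX),
    height: Math.round(rect.height * scaleY)
  };
}

const drawRect = previewToRenderTarget(
  { x: 10, y: 310, width: 150, height: 40 },
  { width: 640, height: 360 },   // assumed preview size in CSS pixels
  { width: 1280, height: 720 }   // default renderTarget size
);
// drawRect is { x: 20, y: 620, width: 300, height: 80 }
```

The result can be spread into `drawWebView` options along with a `zIndex`.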

## Resources

- **Camera mode docs**: https://developers.zoom.us/docs/zoom-apps/guides/camera-mode/
- **Layers API reference**: [../references/layers-api.md](../references/layers-api.md)
- **Sample app**: https://github.com/zoom/zoomapps-customlayout-js
