# Layers API - Immersive Mode

Build custom video layouts that replace the standard gallery view. Position participant video feeds, backgrounds, and web content anywhere on screen.

## Overview

Immersive mode takes over the entire meeting video area. You control where each participant's video appears, add background images, and overlay web content.

**Use cases:** Podcast layout, talk show, classroom, game show, branded meetings.

## Quick Start

```javascript
import zoomSdk from '@zoom/appssdk';

// 1. Configure the SDK with the Layers capabilities
await zoomSdk.config({
  capabilities: [
    'getRunningContext',
    'runRenderingContext', 'closeRenderingContext',
    'drawParticipant', 'clearParticipant',
    'drawImage', 'clearImage',
    'drawWebView', 'clearWebView',
    'getMeetingParticipants', 'onParticipantChange',
    'postMessage', 'onMessage',
    'sendAppInvitationToAllParticipants',
    'onRenderedAppOpened'
  ],
  version: '0.16'
});

// 2. Start immersive mode (Team layout = 'person' cutout, Presentation layout = 'rectangle')
await zoomSdk.runRenderingContext({
  view: 'immersive',
  defaultCutout: 'person'  // Removes backgrounds via AI segmentation
});

// 3. Draw a background (imageData = JS ImageData object, NOT base64)
const canvas = document.createElement('canvas');
canvas.width = 1280;
canvas.height = 720;
const ctx = canvas.getContext('2d');
ctx.fillStyle = '#1a1a2e';
ctx.fillRect(0, 0, 1280, 720);
const imageData = ctx.getImageData(0, 0, 1280, 720);

await zoomSdk.drawImage({
  imageData,
  x: 0, y: 0,
  zIndex: 0
});

// 4. Position participants
const { participants } = await zoomSdk.getMeetingParticipants();

await zoomSdk.drawParticipant({
  participantUUID: participants[0].participantUUID,
  x: 50, y: 100,
  width: 500, height: 400,
  zIndex: 1,
  cutout: 'person'  // Override default if needed
});

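// The second slot is empty when only one person is in the meeting
if (participants.length > 1) {
  await zoomSdk.drawParticipant({
    participantUUID: participants[1].participantUUID,
    x: 730, y: 100,
    width: 500, height: 400,
    zIndex: 1,
    cutout: 'person'
  });
}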
```

## Drawing Methods

### drawParticipant

Position a participant's video feed. In immersive mode, you can draw any participant.

```javascript
await zoomSdk.drawParticipant({
  participantUUID: 'uuid-string',  // From getMeetingParticipants()
  x: 0,          // PixelValue: "Npx", "N%", or number
  y: 0,          // PixelValue
  width: 640,    // PixelValue (aspect ratio maintained)
  height: 480,   // PixelValue (aspect ratio maintained)
  zIndex: 1,     // Stacking order (higher = on top)
  cutout: 'person'  // Optional: "person"|"standard"|"rectangle"|"circle"|"square"|"verticalRectangle"
});
```
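
Percentage values avoid hard-coding a 1280x720 view. A minimal sketch that spaces participants evenly in one row, assuming `"N%"` resolves against the size of the immersive view; `drawRow`, its gap, and the vertical placement are hypothetical:

```javascript
// Hypothetical helper: draw participants in one evenly spaced row.
// Assumption: "N%" values resolve against the immersive view's size.
async function drawRow(sdk, participants, gapPercent = 2) {
  const count = participants.length;
  // One gap at each edge plus one between neighbors = count + 1 gaps
  const width = (100 - gapPercent * (count + 1)) / count;

  for (const [i, p] of participants.entries()) {
    await sdk.drawParticipant({
      participantUUID: p.participantUUID,
      x: `${gapPercent + i * (width + gapPercent)}%`,
      y: '20%',
      width: `${width}%`,
      height: '60%',
      zIndex: 1
    });
  }
}
```

Call it as `await drawRow(zoomSdk, participants)`. With two participants and the default gap, each tile is 47% wide and the tiles start at 2% and 51%.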

**Cutout shapes** (corners are rounded with a 30px radius, except for `"standard"`; minimum version in parentheses):
- `"person"`: AI background removal (v5.9.3+)
- `"standard"`: Full uncropped video with square corners (v5.11.3+)
- `"rectangle"`: Rounded rectangle (v5.11.0+)
- `"circle"`: Circle (v5.11.3+)
- `"square"`: Square with rounded corners (v5.11.3+)
- `"verticalRectangle"`: Vertical rectangle with rounded corners (v5.11.3+)

> **Deprecated:** `participantId`. Use `participantUUID` instead.
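
Because each shape has a minimum version, an app may want a fallback order. A minimal sketch, assuming the versions listed above are Zoom client versions and that you already have the client version as a dotted string; `pickCutout` and `atLeast` are hypothetical helpers, not SDK calls:

```javascript
// Minimum versions copied from the cutout list.
// Assumption: these refer to the Zoom client version.
const CUTOUT_MIN_VERSION = {
  person: '5.9.3',
  standard: '5.11.3',
  rectangle: '5.11.0',
  circle: '5.11.3',
  square: '5.11.3',
  verticalRectangle: '5.11.3'
};

// Hypothetical helper: numeric comparison of "major.minor.patch" strings
function atLeast(version, minimum) {
  const a = version.split('.').map((n) => parseInt(n, 10));
  const b = minimum.split('.').map((n) => parseInt(n, 10));
  for (let i = 0; i < b.length; i++) {
    const diff = (a[i] || 0) - b[i];
    if (diff !== 0) return diff > 0;
  }
  return true;
}

// Hypothetical helper: first supported shape, or undefined if none fit
function pickCutout(preferences, clientVersion) {
  return preferences.find(
    (shape) => shape in CUTOUT_MIN_VERSION &&
      atLeast(clientVersion, CUTOUT_MIN_VERSION[shape])
  );
}

pickCutout(['circle', 'rectangle', 'person'], '5.11.1'); // 'rectangle'
```

The comparison is numeric because string comparison would sort `"5.11"` before `"5.9"`.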

### drawImage

Add images such as backgrounds, overlays, and borders. The method takes a standard JavaScript `ImageData` object (NOT a base64 string):

```javascript
const canvas = document.createElement('canvas');
canvas.width = 1280;
canvas.height = 720;
const ctx = canvas.getContext('2d');
// ... draw on canvas ...
const imageData = ctx.getImageData(0, 0, canvas.width, canvas.height);

const { imageId } = await zoomSdk.drawImage({
  imageData,     // ImageData object from ctx.getImageData()
  x: 0, y: 0,
  zIndex: 0      // Behind participants
});
// Save imageId for clearImage() later
```
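
To use an image file instead of drawn shapes, it first has to pass through a canvas. A minimal sketch using standard browser APIs; `coverRect` and `loadImageData` are hypothetical helpers, and it assumes the file is same-origin or served with CORS headers:

```javascript
// Hypothetical helper: scale the source to cover the target, centered
function coverRect(srcW, srcH, dstW, dstH) {
  const scale = Math.max(dstW / srcW, dstH / srcH);
  const w = srcW * scale;
  const h = srcH * scale;
  return { x: (dstW - w) / 2, y: (dstH - h) / 2, w, h };
}

// Hypothetical helper: load an image file and return its pixels as ImageData
async function loadImageData(url, width, height) {
  const img = new Image();
  img.crossOrigin = 'anonymous'; // Assumption: the host sends CORS headers
  img.src = url;
  await img.decode();

  const canvas = document.createElement('canvas');
  canvas.width = width;
  canvas.height = height;
  const ctx = canvas.getContext('2d');

  // Parts of the image that overflow the canvas are cropped
  const { x, y, w, h } = coverRect(img.naturalWidth, img.naturalHeight, width, height);
  ctx.drawImage(img, x, y, w, h);
  return ctx.getImageData(0, 0, width, height);
}
```

Pass the result as `imageData` to `drawImage()`. A cross-origin image loaded without CORS approval taints the canvas, and `getImageData()` then throws a `SecurityError`.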

### drawWebView

Embed your app's webview as an interactive overlay. Only one webview is allowed per rendering context.

```javascript
await zoomSdk.drawWebView({
  x: 400, y: 600,
  width: 480, height: 100,
  zIndex: 2  // Above the background (0) and participants (1)
});
```

> See [../references/layers-api.md](../references/layers-api.md#drawwebview) for full drawWebView details, webview communication, and the `webviewId` documentation inconsistency.

### Clearing

```javascript
await zoomSdk.clearParticipant({ participantUUID: 'uuid' });
await zoomSdk.clearImage({ imageId: 'id-from-drawImage-response' });
await zoomSdk.clearWebView();  // No params per TypeDoc v0.16.36
```
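
Clearing needs the identifiers from earlier draw calls, so it helps to record them as you draw. A minimal sketch; `LayerTracker` is a hypothetical wrapper around the SDK methods shown on this page:

```javascript
// Hypothetical wrapper: remembers what was drawn so it can be cleared later
class LayerTracker {
  constructor(sdk) {
    this.sdk = sdk;
    this.participants = new Set();
    this.images = new Set();
    this.hasWebView = false;
  }

  async drawParticipant(options) {
    await this.sdk.drawParticipant(options);
    this.participants.add(options.participantUUID);
  }

  async drawImage(options) {
    const { imageId } = await this.sdk.drawImage(options);
    this.images.add(imageId);
    return imageId;
  }

  async drawWebView(options) {
    await this.sdk.drawWebView(options);
    this.hasWebView = true;
  }

  // Clear every tracked layer, then forget the stored identifiers
  async clearAll() {
    for (const participantUUID of this.participants) {
      await this.sdk.clearParticipant({ participantUUID });
    }
    for (const imageId of this.images) {
      await this.sdk.clearImage({ imageId });
    }
    if (this.hasWebView) await this.sdk.clearWebView();

    this.participants.clear();
    this.images.clear();
    this.hasWebView = false;
  }
}
```

Create one with `new LayerTracker(zoomSdk)` and call `clearAll()` before switching to a different layout.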

### Exit Immersive Mode

```javascript
await zoomSdk.closeRenderingContext();
```
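
If a draw call fails during setup, the meeting could be left with a half-drawn view. A minimal sketch that exits on failure, assuming SDK calls reject their promise on error; `startImmersive` and `drawScene` are hypothetical names:

```javascript
// Hypothetical helper: enter immersive mode, exit again if setup fails.
// Assumption: SDK methods reject on error.
async function startImmersive(sdk, drawScene) {
  await sdk.runRenderingContext({ view: 'immersive', defaultCutout: 'person' });
  try {
    await drawScene(sdk);
  } catch (err) {
    await sdk.closeRenderingContext(); // Leave immersive mode
    throw err;                         // Let the caller report the failure
  }
}
```

A `catch` is used rather than `finally` because the context should stay open when drawing succeeds.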

## Complete Example: Podcast Layout

Two hosts side by side on a custom background. Call `zoomSdk.config()` with the Quick Start capabilities before calling `start()`:

```javascript
import zoomSdk from '@zoom/appssdk';

class PodcastLayout {
  constructor() {
    this.active = false;
    this.listening = false;   // Prevents duplicate listeners across restarts
    this.drawn = new Set();   // UUIDs currently on screen
  }

  async start() {
    await zoomSdk.runRenderingContext({ view: 'immersive', defaultCutout: 'person' });
    this.active = true;

    // Draw background
    await this.drawBackground();

    // Position hosts
    const { participants } = await zoomSdk.getMeetingParticipants();
    await this.layoutParticipants(participants);

    // React to participant changes (register once, ignore events after stop())
    if (!this.listening) {
      this.listening = true;
      zoomSdk.addEventListener('onParticipantChange', async () => {
        if (!this.active) return;
        const { participants } = await zoomSdk.getMeetingParticipants();
        await this.layoutParticipants(participants);
      });
    }
  }

  async drawBackground() {
    const canvas = document.createElement('canvas');
    canvas.width = 1280;
    canvas.height = 720;
    const ctx = canvas.getContext('2d');

    // Gradient background
    const gradient = ctx.createLinearGradient(0, 0, 1280, 720);
    gradient.addColorStop(0, '#1a1a2e');
    gradient.addColorStop(1, '#16213e');
    ctx.fillStyle = gradient;
    ctx.fillRect(0, 0, 1280, 720);

    // Title
    ctx.fillStyle = 'white';
    ctx.font = 'bold 32px sans-serif';
    ctx.textAlign = 'center';
    ctx.fillText('The Zoom Podcast', 640, 60);

    const imageData = ctx.getImageData(0, 0, 1280, 720);
    await zoomSdk.drawImage({
      imageData,
      x: 0, y: 0, zIndex: 0
    });
  }

  async layoutParticipants(participants) {
    // Clear anyone who no longer holds one of the two host slots
    const hosts = new Set(participants.slice(0, 2).map((p) => p.participantUUID));
    for (const participantUUID of this.drawn) {
      if (!hosts.has(participantUUID)) {
        // Log and continue so one failed clear does not block the redraw
        await zoomSdk.clearParticipant({ participantUUID }).catch(console.warn);
      }
    }
    this.drawn = hosts;

    if (participants.length === 1) {
      // Single host - centered
      await zoomSdk.drawParticipant({
        participantUUID: participants[0].participantUUID,
        x: 340, y: 100, width: 600, height: 500, zIndex: 1
      });
    } else if (participants.length >= 2) {
      // Two hosts - side by side
      await zoomSdk.drawParticipant({
        participantUUID: participants[0].participantUUID,
        x: 40, y: 100, width: 580, height: 500, zIndex: 1
      });
      await zoomSdk.drawParticipant({
        participantUUID: participants[1].participantUUID,
        x: 660, y: 100, width: 580, height: 500, zIndex: 1
      });
    }
  }

  async stop() {
    this.active = false;  // Set first so late events skip drawing
    this.drawn.clear();
    await zoomSdk.closeRenderingContext();
  }
}
```
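
The podcast layout shows at most two people. For a classroom or game show, the tile positions can be computed instead. A minimal sketch of a near-square grid; `computeGrid` is a hypothetical helper, and its default area and gap are taken from the two-host coordinates:

```javascript
// Hypothetical helper: tile rectangles for `count` participants.
// Defaults mirror the two-host area (x 40 to 1240, y 100 to 600).
function computeGrid(count, area = { x: 40, y: 100, width: 1200, height: 500 }, gap = 40) {
  if (count <= 0) return [];
  const cols = Math.ceil(Math.sqrt(count));
  const rows = Math.ceil(count / cols);
  const width = Math.floor((area.width - gap * (cols - 1)) / cols);
  const height = Math.floor((area.height - gap * (rows - 1)) / rows);

  // Fill left to right, then top to bottom
  return Array.from({ length: count }, (_, i) => ({
    x: area.x + (i % cols) * (width + gap),
    y: area.y + Math.floor(i / cols) * (height + gap),
    width,
    height
  }));
}
```

Spread each rectangle into a draw call, for example `drawParticipant({ participantUUID, ...tiles[i], zIndex: 1 })`. For two participants it yields the same 580x500 tiles at x = 40 and x = 660.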

## HiDPI Support

On Retina/HiDPI displays, multiply numeric coordinates and sizes by `window.devicePixelRatio`:

```javascript
const dpr = window.devicePixelRatio || 1;

await zoomSdk.drawParticipant({
  participantUUID: uuid,  // From getMeetingParticipants()
  x: 100 * dpr,
  y: 100 * dpr,
  width: 640 * dpr,
  height: 480 * dpr,
  zIndex: 1
});
```
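
The ratio can be fractional (for example 1.5), so it is convenient to scale and round in one place. A minimal sketch for plain numbers; `scaleRect` is a hypothetical helper:

```javascript
// Hypothetical helper: scale numeric PixelValues and round to whole pixels.
function scaleRect(rect, dpr) {
  const scale = (v) => Math.round(v * dpr);
  return {
    x: scale(rect.x),
    y: scale(rect.y),
    width: scale(rect.width),
    height: scale(rect.height)
  };
}

scaleRect({ x: 100, y: 100, width: 640, height: 480 }, 1.5);
// { x: 150, y: 150, width: 960, height: 720 }
```

In the app, pass `window.devicePixelRatio || 1` as `dpr` and spread the result into the `drawParticipant` options.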

## Multi-Participant Sync

The host controls the layout. Use Socket.IO to send layout changes to your backend, which must rebroadcast them so every participant's app draws the same layout:

```javascript
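import zoomSdk from '@zoom/appssdk';
import { io } from 'socket.io-client';

const socket = io();  // Connects to the origin that served the app

// Host sends the layout to your backend, which relays it to all participants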
socket.emit('layout-change', {
  participants: [
    { uuid: 'a', x: 40, y: 100, w: 580, h: 500 },
    { uuid: 'b', x: 660, y: 100, w: 580, h: 500 }
  ]
});

// All participants apply the layout
socket.on('layout-change', async (layout) => {
  for (const p of layout.participants) {
    await zoomSdk.drawParticipant({
      participantUUID: p.uuid,
      x: p.x, y: p.y, width: p.w, height: p.h, zIndex: 1
    });
  }
});
```
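
A client `emit` only reaches the server, so the backend needs a relay. A minimal sketch of the server side, assuming one Socket.IO room per meeting and a `meetingId` sent in the handshake `auth` payload; `registerLayoutRelay`, `meetingId`, and the `isHost` check are hypothetical and belong to your app:

```javascript
// Hypothetical relay. `io` is a Socket.IO Server instance;
// `isHost(socket, meetingId)` is your own authorization check.
function registerLayoutRelay(io, isHost) {
  const lastLayout = new Map(); // meetingId -> most recent layout

  io.on('connection', (socket) => {
    // Assumption: clients send meetingId in the handshake auth payload
    const { meetingId } = socket.handshake.auth;
    socket.join(meetingId);

    // Late joiners receive the current layout right away
    if (lastLayout.has(meetingId)) {
      socket.emit('layout-change', lastLayout.get(meetingId));
    }

    socket.on('layout-change', (layout) => {
      if (!isHost(socket, meetingId)) return; // Ignore non-hosts
      lastLayout.set(meetingId, layout);
      io.to(meetingId).emit('layout-change', layout); // Includes the sender
    });
  });
}
```

Clients would connect with `io({ auth: { meetingId } })`. Emitting through `io.to(...)` instead of `socket.to(...)` means the host also receives the event and redraws through the same handler.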

## Performance Tips

- Use `requestAnimationFrame` to pace animations
- Minimize `drawImage` calls by batching changes into a single image
- Pre-render complex backgrounds to a canvas once and reuse the `ImageData`
- Keep `zIndex` values low (0-10)
- Clear unused elements to free resources
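
The first two tips can be combined by collapsing a burst of updates into one call per frame. A minimal sketch; `createCoalescer` is a hypothetical helper, and the `schedule` parameter exists only so the timing source can be swapped:

```javascript
// Hypothetical helper: keep only the latest value and apply it once per frame
function createCoalescer(apply, schedule = (cb) => requestAnimationFrame(cb)) {
  let latest;
  let scheduled = false;

  return (value) => {
    latest = value;        // Newer updates overwrite older ones
    if (scheduled) return; // A frame callback is already queued
    scheduled = true;
    schedule(() => {
      scheduled = false;
      apply(latest);
    });
  };
}
```

For example, wrap a function that renders a scoreboard and calls `drawImage`, then invoke the wrapper on every score change. The sketch does not wait for an async `apply` to finish, so slow draws can still overlap across frames.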

## Resources

- **Layers docs**: https://developers.zoom.us/docs/zoom-apps/guides/layers-api/
- **Layers API reference**: [../references/layers-api.md](../references/layers-api.md)
- **Sample app**: https://github.com/zoom/zoomapps-customlayout-js
