# Quick Start - Hello World Zoom App

A complete, working Zoom App with an Express backend and a Zoom Apps SDK frontend.

## Prerequisites

- Node.js 18+
- ngrok account (free tier works)
- Zoom Marketplace app (type: "Zoom App")

## Project Setup

### package.json

```json
{
  "name": "zoom-app-hello-world",
  "version": "1.0.0",
  "scripts": {
    "start": "node server.js",
    "dev": "nodemon server.js"
  },
  "dependencies": {
    "express": "^4.18.0",
    "cookie-session": "^2.0.0",
    "axios": "^1.6.0",
    "dotenv": "^16.0.0"
  },
  "devDependencies": {
    "nodemon": "^3.0.0"
  }
}
```

### .env

```ini
# App credentials, copied from the Zoom Marketplace "App Credentials" page
ZOOM_APP_CLIENT_ID=your_client_id
ZOOM_APP_CLIENT_SECRET=your_client_secret
# Public HTTPS URL of the /auth route; use the same value for the Marketplace Redirect URL
ZOOM_APP_REDIRECT_URI=https://xxxxx.ngrok.io/auth
# Key passed to cookie-session in server.js
SESSION_SECRET=generate_a_random_string_here
```

### server.js

```javascript
require('dotenv').config();
const express = require('express');
const crypto = require('crypto');
const cookieSession = require('cookie-session');
const axios = require('axios');

const app = express();

// ngrok terminates TLS and forwards plain HTTP. Trust its X-Forwarded-Proto
// header so the request counts as HTTPS; otherwise the `secure` session
// cookie below is never set.
app.set('trust proxy', 1);

// OWASP security headers (required for Marketplace approval).
// Registered before express.static so that index.html gets them too.
app.use((req, res, next) => {
  res.setHeader('Strict-Transport-Security', 'max-age=31536000');
  res.setHeader('X-Content-Type-Options', 'nosniff');
  res.setHeader('Content-Security-Policy', "frame-ancestors 'self' zoom.us *.zoom.us");
  res.setHeader('Referrer-Policy', 'same-origin');
  next();
});

app.use(express.json());
app.use(express.static('public'));

// Cookie session - SameSite=None required for Zoom embedded browser
app.use(cookieSession({
  name: 'session',
  keys: [process.env.SESSION_SECRET],
  maxAge: 24 * 60 * 60 * 1000, // 24 hours
  sameSite: 'none',
  secure: true
}));

// Step 1: Install - store the PKCE verifier and state in the session,
// then send the browser to Zoom's authorization page
app.get('/install', (req, res) => {
  const randomHex = (byteCount) => crypto.randomBytes(byteCount).toString('hex');

  const codeVerifier = randomHex(32);
  const csrfState = randomHex(16);
  // S256 challenge: base64url(SHA-256(verifier))
  const codeChallenge = crypto
    .createHash('sha256')
    .update(codeVerifier)
    .digest('base64url');

  // The /auth callback reads both values back from the session
  Object.assign(req.session, { codeVerifier, state: csrfState });

  const { ZOOM_APP_CLIENT_ID, ZOOM_APP_REDIRECT_URI } = process.env;
  const query = [
    `client_id=${ZOOM_APP_CLIENT_ID}`,
    'response_type=code',
    `redirect_uri=${encodeURIComponent(ZOOM_APP_REDIRECT_URI)}`,
    `code_challenge=${codeChallenge}`,
    'code_challenge_method=S256',
    `state=${csrfState}`
  ].join('&');

  res.redirect(`https://zoom.us/oauth/authorize?${query}`);
});

// Step 2: OAuth callback - exchange code for tokens, then redirect to the
// deeplink that opens the app in the Zoom client.
// Responds 403 on a bad state, 400 when no code is sent, 500 if a Zoom call fails.
app.get('/auth', async (req, res) => {
  const { code, state } = req.query;
  const { state: expectedState, codeVerifier } = req.session;

  // Require a stored state: without this check, a request with no `state`
  // and no session would pass because undefined === undefined.
  if (!expectedState || state !== expectedState) {
    return res.status(403).send('Invalid state');
  }

  // Clear both values so they cannot be reused for another callback
  delete req.session.state;
  delete req.session.codeVerifier;

  if (!code) {
    return res.status(400).send('Missing authorization code');
  }

  try {
    // Exchange authorization code for tokens
    const tokenResponse = await axios.post('https://zoom.us/oauth/token', null, {
      params: {
        grant_type: 'authorization_code',
        code,
        redirect_uri: process.env.ZOOM_APP_REDIRECT_URI,
        code_verifier: codeVerifier
      },
      headers: {
        'Authorization': 'Basic ' + Buffer.from(
          `${process.env.ZOOM_APP_CLIENT_ID}:${process.env.ZOOM_APP_CLIENT_SECRET}`
        ).toString('base64')
      }
    });

    // NOTE: cookie-session keeps this data in the client's cookie (signed, not
    // encrypted). Use a server-side token store in production.
    req.session.tokens = tokenResponse.data;

    // Get deeplink to open app in Zoom client
    const deeplink = await axios.post('https://api.zoom.us/v2/zoomapp/deeplink',
      { action: '' },
      { headers: { 'Authorization': `Bearer ${tokenResponse.data.access_token}` } }
    );

    res.redirect(deeplink.data.deeplink);
  } catch (error) {
    console.error('OAuth error:', error.response?.data || error.message);
    res.status(500).send('Authorization failed');
  }
});

// Frontend auth probe: succeeds when the session holds tokens, 401 otherwise
app.get('/api/user', ({ session }, res) => {
  if (session.tokens) {
    res.json({ authenticated: true });
  } else {
    res.status(401).json({ error: 'Not authenticated' });
  }
});

// Listen on PORT from the environment, or 3000 when it is unset or empty
const PORT = process.env.PORT ? process.env.PORT : 3000;
const logStartup = () => {
  console.log(`Server running on port ${PORT}`);
};
app.listen(PORT, logStartup);
```

### public/index.html

```html
<!DOCTYPE html>
<html>
<head>
  <title>My Zoom App</title>
  <!-- Zoom Apps SDK; the inline script in the body reads it from window.zoomSdk -->
  <script src="https://appssdk.zoom.us/sdk.js"></script>
  <!-- .info styles status cards; .error styles the fallback messages -->
  <style>
    body { font-family: -apple-system, sans-serif; padding: 20px; }
    .info { background: #f0f4f8; padding: 16px; border-radius: 8px; margin: 12px 0; }
    .error { background: #fff0f0; color: #c00; padding: 16px; border-radius: 8px; }
    button { padding: 10px 20px; background: #2d8cff; color: white; border: none; border-radius: 4px; cursor: pointer; }
  </style>
</head>
<body>
  <h1>Hello Zoom App!</h1>
  <!-- The timeout fallback matches this placeholder text exactly; keep the two in sync -->
  <div id="content">Loading...</div>

  <script>
    // CRITICAL: bind the SDK under a different name. Declaring "let zoomSdk"
    // causes a SyntaxError (presumably sdk.js already declares that global).
    const { zoomSdk: sdk } = window;

    /**
     * Configures the SDK and renders the running context into #content.
     * In a meeting or webinar it also shows meeting/user details and a Share button.
     * If any SDK call fails, the error is logged and an install link is shown.
     */
    async function init() {
      // SDK values such as the topic and screen name end up in innerHTML,
      // so markup characters are replaced with numeric entities.
      const escapeHtml = (value) =>
        String(value).replace(/[&<>"']/g, (ch) => `&#${ch.charCodeAt(0)};`);

      try {
        const configResponse = await sdk.config({
          capabilities: [
            'shareApp',
            'getMeetingContext',
            'getUserContext',
            'openUrl'
          ],
          version: '0.16'
        });

        const context = configResponse.runningContext;
        let html = `<div class="info"><strong>Running in:</strong> ${escapeHtml(context)}</div>`;

        if (context === 'inMeeting' || context === 'inWebinar') {
          const meeting = await sdk.getMeetingContext();
          const user = await sdk.getUserContext();

          html += `<div class="info"><strong>Meeting:</strong> ${escapeHtml(meeting.meetingTopic || meeting.meetingID)}</div>`;
          html += `<div class="info"><strong>User:</strong> ${escapeHtml(user.screenName)} (${escapeHtml(user.role)})</div>`;
          html += `<button onclick="shareApp()">Share App</button>`;
        } else {
          html += `<div class="info">Open this app during a meeting for full features.</div>`;
        }

        document.getElementById('content').innerHTML = html;
      } catch (error) {
        // Treated as "not running inside Zoom"; log the cause so that other
        // SDK failures are still visible while debugging.
        console.error('SDK init failed:', error);
        document.getElementById('content').innerHTML =
          '<div class="error">Not running inside Zoom client. ' +
          '<a href="/install">Install App</a> to get started.</div>';
      }
    }

    async function shareApp() {
      try {
        await sdk.shareApp();
      } catch (e) {
        console.error('Share failed:', e);
      }
    }

    // Start initialization; if nothing has rendered after 3 seconds, show a timeout notice
    document.addEventListener('DOMContentLoaded', () => {
      const showTimeoutIfStillLoading = () => {
        const content = document.getElementById('content');
        // init() already replaced the placeholder
        if (content.textContent !== 'Loading...') return;
        content.innerHTML =
          '<div class="error">SDK timed out. <a href="/install">Install App</a></div>';
      };

      init();
      setTimeout(showTimeoutIfStillLoading, 3000);
    });
  </script>
</body>
</html>
```

## Running Locally

```bash
# 1. Install dependencies
npm install

# 2. Start the ngrok tunnel to the server's default port (3000).
#    Leave it running and use a second terminal for the remaining steps.
ngrok http 3000

# 3. Copy the https URL that ngrok prints (e.g., https://abc123.ngrok.io)

# 4. Update .env with the ngrok URL, keeping the /auth path
# ZOOM_APP_REDIRECT_URI=https://abc123.ngrok.io/auth

# 5. Start the server (after editing .env, which is read at startup)
npm run dev
```

## Marketplace Configuration

In [Zoom Marketplace](https://marketplace.zoom.us/) -> Your App (replace `abc123.ngrok.io` with your own ngrok hostname):

1. **App Credentials**: Copy Client ID and Secret to `.env`
2. **Feature tab** -> Zoom App:
   - **Home URL**: `https://abc123.ngrok.io`
   - **Redirect URL**: `https://abc123.ngrok.io/auth`
   - **Domain Allow List**: `abc123.ngrok.io`
3. **Scopes tab**: Add `zoomapp:inmeeting`
4. **Local Test**: Click your app's name in the Zoom client sidebar to open it

## Next Steps

- Add [In-Client OAuth](in-client-oauth.md) for seamless re-authorization
- Add [Layers API](layers-immersive.md) for immersive experiences
- Review [Security](../concepts/security.md) headers for Marketplace approval
