# Zoom Apps SDK - API Reference

Complete reference for all @zoom/appssdk methods organized by category.

## Initialization

### config(options)

**Must be called first.** Initializes the SDK and declares capabilities.

```javascript
const configResponse = await zoomSdk.config({
  capabilities: ['getMeetingContext', 'shareApp', ...],
  version: '0.16'
});
// Returns: { runningContext, clientVersion, unsupportedApis }
```
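
Because `config()` must finish before any other call, it can help to share one promise across the app. This is a minimal sketch: `createSdkReady` is a hypothetical helper (not part of the SDK), and `sdk` stands for the `zoomSdk` object.

```javascript
// Hypothetical helper: calls config() once and reuses the same promise afterwards.
function createSdkReady(sdk, options) {
  let pending = null;

  return function ready() {
    if (!pending) {
      pending = sdk.config(options).catch((err) => {
        pending = null; // Forget the failed attempt so the next call retries
        throw err;
      });
    }
    return pending;
  };
}
```

Create it once at startup with `const ready = createSdkReady(zoomSdk, options)`, then `await ready()` before each SDK call.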

### getSupportedJsApis()

Returns the APIs available in the current client.

```javascript
const { supportedApis } = await zoomSdk.getSupportedJsApis();
// Returns: { supportedApis: ['getMeetingContext', 'shareApp', ...] }
```
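
One way to use this list is to guard optional features on older clients. A minimal sketch, where `callIfSupported` and its `{ supported, result }` return shape are hypothetical and `sdk` stands for `zoomSdk`:

```javascript
// Hypothetical helper: invokes an SDK method only if the client reports support for it.
async function callIfSupported(sdk, name, ...args) {
  const { supportedApis } = await sdk.getSupportedJsApis();
  if (!supportedApis.includes(name)) {
    return { supported: false }; // Caller can hide or disable the feature
  }
  return { supported: true, result: await sdk[name](...args) };
}
```

For example, `await callIfSupported(zoomSdk, 'listCameras')` skips the call on clients that do not list `listCameras`.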

## Context APIs

### getMeetingContext()

```javascript
const context = await zoomSdk.getMeetingContext();
// { meetingID, meetingTopic, meetingStatus }
```

### getUserContext()

```javascript
const user = await zoomSdk.getUserContext();
// { screenName, role, participantId, status }
// role: 'host' | 'coHost' | 'attendee' | 'panelist'
// status: 'authorized' | 'authenticated' | 'unauthenticated'
```

### getRunningContext()

```javascript
const { context } = await zoomSdk.getRunningContext();
// 'inMeeting' | 'inMainClient' | 'inWebinar' | 'inImmersive' | ...
```
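
The running context can decide whether meeting data is worth requesting at all. In this sketch, `loadMeetingInfo` is a hypothetical helper, and the set of contexts treated as "inside a meeting" is an assumption to adjust for your app.

```javascript
// Assumption: these contexts have an active meeting or webinar to query.
const MEETING_CONTEXTS = new Set(['inMeeting', 'inWebinar', 'inImmersive']);

// Hypothetical helper: fetches meeting details only when the app runs in one of those contexts.
async function loadMeetingInfo(sdk) {
  const { context } = await sdk.getRunningContext();
  if (!MEETING_CONTEXTS.has(context)) {
    return { context, meeting: null }; // e.g. 'inMainClient'
  }
  return { context, meeting: await sdk.getMeetingContext() };
}
```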

### getMeetingUUID()

```javascript
const { meetingUUID } = await zoomSdk.getMeetingUUID();
```

### getMeetingJoinUrl()

```javascript
const { joinUrl } = await zoomSdk.getMeetingJoinUrl();
```

### getMeetingParticipants()

```javascript
const { participants } = await zoomSdk.getMeetingParticipants();
// [{ participantId, participantUUID, screenName, role }]
```

### getRecordingContext()

```javascript
const recording = await zoomSdk.getRecordingContext();
// { cloudRecordingStatus, localRecordingStatus }
```

## Authorization APIs

### authorize(options)

Starts In-Client OAuth, so the user authorizes inside the Zoom client without a browser redirect.

```javascript
await zoomSdk.authorize({ codeChallenge: '...', state: '...' });
// onAuthorized event fires with { code, state }
```
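
The `codeChallenge` and `state` values are typically generated on the app's backend. Below is a minimal Node.js sketch, assuming `codeChallenge` follows the PKCE S256 method from RFC 7636; `toCodeChallenge` and `createAuthRequest` are hypothetical helpers.

```javascript
const { createHash, randomBytes } = require('node:crypto');

// Assumption: S256 method, i.e. base64url(SHA-256(verifier)) without padding.
function toCodeChallenge(codeVerifier) {
  return createHash('sha256').update(codeVerifier).digest('base64url');
}

// Hypothetical helper: builds the values needed for one authorization attempt.
function createAuthRequest() {
  const codeVerifier = randomBytes(32).toString('base64url'); // 43 characters
  return {
    codeVerifier, // Keep on the server for the token exchange
    codeChallenge: toCodeChallenge(codeVerifier), // Send to the client for authorize()
    state: randomBytes(16).toString('hex') // Compare with the state from onAuthorized
  };
}
```

Only `codeChallenge` and `state` go to the client. The verifier stays server-side, so an intercepted `code` cannot be redeemed on its own.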

### promptAuthorize()

Prompts guest (`unauthenticated`) and signed-in (`authenticated`) users to authorize the app.

```javascript
await zoomSdk.promptAuthorize();
```
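
The `status` field from `getUserContext()` indicates whether the prompt is needed. A minimal sketch, where `ensureAuthorized` is a hypothetical helper.

```javascript
// Hypothetical helper: returns true if already authorized, otherwise prompts and returns false.
async function ensureAuthorized(sdk) {
  const { status } = await sdk.getUserContext();
  if (status === 'authorized') return true;

  // status is 'authenticated' or 'unauthenticated'
  await sdk.promptAuthorize();
  return false;
}
```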

## Meeting Action APIs

### shareApp()

```javascript
await zoomSdk.shareApp();
```

### sendAppInvitation(options)

```javascript
await zoomSdk.sendAppInvitation({ participantUUIDs: ['uuid1'], action: 'open' });
```
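
The UUIDs usually come from `getMeetingParticipants()`. This sketch invites everyone with a given role; `inviteByRole` is a hypothetical helper, and it reuses the option shape from the call above, which is worth checking against the SDK reference for your version.

```javascript
// Hypothetical helper: invites participants whose role matches and returns how many were invited.
async function inviteByRole(sdk, role) {
  const { participants } = await sdk.getMeetingParticipants();
  const participantUUIDs = participants
    .filter((p) => p.role === role)
    .map((p) => p.participantUUID);

  if (participantUUIDs.length === 0) return 0; // Nobody matches, so skip the call

  // Assumption: option names match the sendAppInvitation() example in this reference
  await sdk.sendAppInvitation({ participantUUIDs, action: 'open' });
  return participantUUIDs.length;
}
```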

### sendAppInvitationToAllParticipants()

```javascript
await zoomSdk.sendAppInvitationToAllParticipants();
```

### sendAppInvitationToMeetingOwner()

```javascript
await zoomSdk.sendAppInvitationToMeetingOwner();
```

### showAppInvitationDialog()

```javascript
await zoomSdk.showAppInvitationDialog();
```

## UI APIs

### expandApp(options)

```javascript
await zoomSdk.expandApp({ action: 'expand' }); // or 'collapse'
```

### openUrl(options)

```javascript
await zoomSdk.openUrl({ url: 'https://example.com' });
```

### showNotification(options)

```javascript
await zoomSdk.showNotification({ title: 'Alert', message: 'Something happened!', type: 'info' });
```

## Media APIs

### listCameras()

```javascript
const { cameras } = await zoomSdk.listCameras();
```

### setVirtualBackground(options)

```javascript
await zoomSdk.setVirtualBackground({ imageData: 'base64-data' });
```

### removeVirtualBackground()

```javascript
await zoomSdk.removeVirtualBackground();
```

### setVideoMirrorEffect(options)

```javascript
await zoomSdk.setVideoMirrorEffect({ mirrorMyVideo: true });
```

### allowParticipantToRecord(options)

```javascript
await zoomSdk.allowParticipantToRecord({ participantUUID: 'uuid', action: 'grant' });
```

### cloudRecording(options)

```javascript
await zoomSdk.cloudRecording({ action: 'start' }); // or 'stop', 'pause', 'resume'
```

## Communication APIs

### connect()

Connects the app instance running in the meeting with the instance running in the main client so they can exchange messages.

```javascript
await zoomSdk.connect();
```

### postMessage(options)

```javascript
await zoomSdk.postMessage({ payload: JSON.stringify({ type: 'update', data: {...} }) });
```
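
Both instances need to agree on the `{ type, data }` envelope. A minimal sketch of a matching pair, where `encodeMessage` and `decodeMessage` are hypothetical helpers; it assumes the receiving side can extract the same JSON string that was sent.

```javascript
// Hypothetical helper: builds the options object passed to postMessage().
function encodeMessage(type, data) {
  return { payload: JSON.stringify({ type, data }) };
}

// Hypothetical helper: parses a received JSON string, returning null if it is malformed.
function decodeMessage(payload) {
  try {
    const message = JSON.parse(payload);
    // Reject valid JSON that does not carry a string "type" field
    return typeof message?.type === 'string' ? message : null;
  } catch {
    return null; // Not valid JSON
  }
}
```

Send with `await zoomSdk.postMessage(encodeMessage('update', { count: 1 }))`, and branch on `type` after decoding.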

## Layers APIs

### runRenderingContext(options)

```javascript
await zoomSdk.runRenderingContext({ view: 'immersive' }); // or 'camera'
```

### closeRenderingContext()

```javascript
await zoomSdk.closeRenderingContext();
```
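
Pairing the two calls in `try`/`finally` keeps a failed draw from leaving the rendering context open. A minimal sketch, where `withRenderingContext` and its `session` callback are hypothetical:

```javascript
// Hypothetical helper: opens a rendering context, runs the session, then always closes it.
async function withRenderingContext(sdk, view, session) {
  await sdk.runRenderingContext({ view }); // 'immersive' or 'camera'
  try {
    return await session();
  } finally {
    await sdk.closeRenderingContext(); // Runs whether session() resolves or rejects
  }
}
```

The context closes as soon as `session()` settles, so the callback should stay pending for as long as the view needs to remain visible.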

### drawParticipant(options)

```javascript
await zoomSdk.drawParticipant({ participantUUID: 'uuid', x: 0, y: 0, width: 640, height: 480, zIndex: 1 });
```
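
To draw several participants, the app has to compute each rectangle itself. This sketch builds a near-square grid; `gridLayout` is a hypothetical helper, and it assumes `width` and `height` describe the drawable area in pixels.

```javascript
// Hypothetical helper: returns one drawParticipant() options object per UUID.
function gridLayout(participantUUIDs, width, height) {
  if (participantUUIDs.length === 0) return [];

  const cols = Math.ceil(Math.sqrt(participantUUIDs.length));
  const rows = Math.ceil(participantUUIDs.length / cols);
  const cellWidth = Math.floor(width / cols);
  const cellHeight = Math.floor(height / rows);

  // Fill left to right, then top to bottom
  return participantUUIDs.map((participantUUID, i) => ({
    participantUUID,
    x: (i % cols) * cellWidth,
    y: Math.floor(i / cols) * cellHeight,
    width: cellWidth,
    height: cellHeight,
    zIndex: 1
  }));
}
```

Each entry can be passed directly to `zoomSdk.drawParticipant()`.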

### clearParticipant(options)

```javascript
await zoomSdk.clearParticipant({ participantUUID: 'uuid' });
```

### drawImage(options)

```javascript
await zoomSdk.drawImage({ imageData: canvas.toDataURL(), x: 0, y: 0, width: 1280, height: 720, zIndex: 0 });
```

### clearImage(options)

```javascript
await zoomSdk.clearImage({ imageId: 'id' });
```
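
Replacing an image means remembering the ID of the previous one. A minimal sketch, assuming `drawImage()` resolves with `{ imageId }`; `createImageSlot` is a hypothetical helper.

```javascript
// Hypothetical helper: keeps one image on screen at a time.
function createImageSlot(sdk) {
  let currentId = null;

  return async function replace(options) {
    // Assumption: drawImage() resolves with the new image's ID
    const { imageId } = await sdk.drawImage(options);
    const previousId = currentId;
    currentId = imageId;

    // Clear the old image only after the new one is drawn
    if (previousId !== null) await sdk.clearImage({ imageId: previousId });
    return imageId;
  };
}
```

Drawing before clearing is meant to avoid a blank gap between the two images.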

### drawWebView(options)

```javascript
await zoomSdk.drawWebView({ webviewId: 'my-view', x: 0, y: 0, width: 400, height: 300, zIndex: 2 });
```

### clearWebView(options)

```javascript
await zoomSdk.clearWebView({ webviewId: 'my-view' });
```

## Collaborate APIs

### startCollaborate(options)

```javascript
await zoomSdk.startCollaborate({ shareScreen: true });
```

## Event Listeners

```javascript
zoomSdk.addEventListener('onMeeting', (event) => { ... });
zoomSdk.removeEventListener('onMeeting', handler);
```
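
When a view listens to several events, a small wrapper can tie each registration to its cleanup. A minimal sketch, where `subscribe` is a hypothetical helper and `sdk` stands for `zoomSdk`:

```javascript
// Hypothetical helper: registers { eventName: handler } pairs and returns one cleanup function.
function subscribe(sdk, handlers) {
  const entries = Object.entries(handlers);
  for (const [eventName, handler] of entries) {
    sdk.addEventListener(eventName, handler);
  }

  return function unsubscribe() {
    // Pass back the exact function references that were registered
    for (const [eventName, handler] of entries) {
      sdk.removeEventListener(eventName, handler);
    }
  };
}
```

Call the returned function when the view is torn down, for example from a React `useEffect` cleanup.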

See **[events.md](events.md)** for the complete event reference.

## Resources

- **SDK Reference**: https://appssdk.zoom.us/
- **Capabilities list**: https://developers.zoom.us/docs/zoom-apps/
