# Zoom Apps SDK Environment Variables

## Standard `.env` keys

| Variable | Required | Used for | Where to find or set |
| --- | --- | --- | --- |
| `ZOOM_APP_CLIENT_ID` | Yes | OAuth and app identity | Zoom Marketplace -> your Zoom App -> App Credentials |
| `ZOOM_APP_CLIENT_SECRET` | Yes | OAuth token exchange | Zoom Marketplace -> your Zoom App -> App Credentials |
| `ZOOM_APP_REDIRECT_URI` | Yes | OAuth callback URL | Zoom Marketplace -> your Zoom App -> OAuth allow list / redirect settings |
| `ZOOM_APP_URL` | Usually | URL loaded by the Zoom client | Zoom Marketplace -> your Zoom App -> Basic Information (Development URL / Home URL) |
| `ZOOM_APP_BASE_URL` | Optional | Internal base URL alias | Set to your deployed app origin |
| `SESSION_SECRET` | Recommended | Session signing/encryption | Generate and manage in your own secret manager |
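
One way to apply the `Required` column is to validate these keys once at server startup. This is a minimal sketch, assuming a Python backend and that the `.env` values are already loaded into the process environment. `ZoomAppConfig` and `load_config` are hypothetical names, not part of the Zoom Apps SDK.

```python
import os
from dataclasses import dataclass, field
from typing import Mapping, Optional

# Keys marked "Yes" in the Required column.
REQUIRED_KEYS = (
    "ZOOM_APP_CLIENT_ID",
    "ZOOM_APP_CLIENT_SECRET",
    "ZOOM_APP_REDIRECT_URI",
)


# Hypothetical container, not a Zoom SDK type.
@dataclass(frozen=True)
class ZoomAppConfig:
    client_id: str
    # repr=False keeps secrets out of log lines that print the config.
    client_secret: str = field(repr=False)
    redirect_uri: str
    app_url: Optional[str] = None
    base_url: Optional[str] = None
    session_secret: Optional[str] = field(default=None, repr=False)


# Hypothetical helper; assumes .env values are already in the environment.
def load_config(env: Mapping[str, str] = os.environ) -> ZoomAppConfig:
    # Treat unset and empty values alike, and report all missing keys at once.
    missing = [key for key in REQUIRED_KEYS if not env.get(key)]
    if missing:
        raise RuntimeError("Missing required env vars: " + ", ".join(missing))
    return ZoomAppConfig(
        client_id=env["ZOOM_APP_CLIENT_ID"],
        client_secret=env["ZOOM_APP_CLIENT_SECRET"],
        redirect_uri=env["ZOOM_APP_REDIRECT_URI"],
        app_url=env.get("ZOOM_APP_URL"),
        base_url=env.get("ZOOM_APP_BASE_URL"),
        session_secret=env.get("SESSION_SECRET"),
    )
```

Failing at startup surfaces a missing key before a user reaches the OAuth callback. One way to produce a `SESSION_SECRET` value for your secret manager is `python -c "import secrets; print(secrets.token_hex(32))"`.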

## Runtime-only values

- `ZOOM_ACCESS_TOKEN`
- `ZOOM_REFRESH_TOKEN`

Zoom issues these tokens during the OAuth flow; obtain them at runtime and do not hardcode them in repo files.
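
The sketch below shows where these two values could come from: a server-side exchange of an authorization code for tokens. It assumes the standard OAuth 2.0 authorization code grant with HTTP Basic client authentication, the token URL `https://zoom.us/oauth/token`, and `access_token` / `refresh_token` response fields; confirm these against Zoom's OAuth docs. The helper names are hypothetical, and PKCE parameters and error handling are left out.

```python
import base64
import json
import urllib.parse
import urllib.request
from typing import Any, Dict, Mapping

# Assumption: confirm this endpoint against Zoom's OAuth docs.
TOKEN_URL = "https://zoom.us/oauth/token"


# Hypothetical helper: builds the request without sending it.
def build_token_request(
    code: str, client_id: str, client_secret: str, redirect_uri: str
) -> urllib.request.Request:
    # Assumption: HTTP Basic auth, base64("client_id:client_secret").
    credentials = base64.b64encode(f"{client_id}:{client_secret}".encode()).decode()
    body = urllib.parse.urlencode({
        "grant_type": "authorization_code",
        "code": code,
        "redirect_uri": redirect_uri,
    }).encode()
    return urllib.request.Request(
        TOKEN_URL,
        data=body,
        method="POST",
        headers={
            "Authorization": f"Basic {credentials}",
            "Content-Type": "application/x-www-form-urlencoded",
        },
    )


# Hypothetical helper: maps assumed OAuth 2.0 response fields to the names above.
def extract_tokens(payload: Mapping[str, Any]) -> Dict[str, str]:
    return {
        "ZOOM_ACCESS_TOKEN": payload["access_token"],
        "ZOOM_REFRESH_TOKEN": payload["refresh_token"],
    }


# Hypothetical helper: sends the request and returns the tokens to the caller.
def exchange_code(
    code: str, client_id: str, client_secret: str, redirect_uri: str
) -> Dict[str, str]:
    request = build_token_request(code, client_id, client_secret, redirect_uri)
    with urllib.request.urlopen(request, timeout=10) as response:
        return extract_tokens(json.load(response))
```

The tokens are returned to the caller rather than written to disk, so the caller can place them in a server-side session or secret store instead of a tracked file.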

## Notes

- Keep `ZOOM_APP_CLIENT_SECRET` server-side only; never include it in frontend code loaded by the Zoom client.
- Use separate development and production app credentials.
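
Both notes can be enforced in code. This is a minimal sketch, assuming the frontend needs only the client ID and app URL, and that each stage keeps its credentials in its own file. `PUBLIC_KEYS`, the `.env.development` / `.env.production` file names, and both helpers are hypothetical.

```python
from typing import Dict, Mapping

# Assumption: the frontend needs only these two non-secret values.
PUBLIC_KEYS = ("ZOOM_APP_CLIENT_ID", "ZOOM_APP_URL")

# Hypothetical file names, one per set of app credentials.
ENV_FILES = {
    "development": ".env.development",
    "production": ".env.production",
}


# Hypothetical helper: copies only allow-listed keys that are present.
def public_config(env: Mapping[str, str]) -> Dict[str, str]:
    return {key: env[key] for key in PUBLIC_KEYS if key in env}


# Hypothetical helper: rejects unknown stages instead of falling back to a default.
def env_file_for(stage: str) -> str:
    if stage not in ENV_FILES:
        raise ValueError(f"Unknown stage: {stage!r}")
    return ENV_FILES[stage]
```

An allow list keeps any newly added secret private by default, whereas a deny list exposes it until someone remembers to add it.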
