# Zoom Apps SDK - Events Reference

Subscribe to events to respond to meeting, user, and app state changes.

**IMPORTANT**: Register event listeners only AFTER the `zoomSdk.config()` call succeeds. Every event you subscribe to must be listed in the `capabilities` array passed to `config()`.

## Subscribing to Events

```javascript
import zoomSdk from '@zoom/appssdk';

await zoomSdk.config({
  capabilities: ['onMeeting', 'onParticipantChange', 'onAuthorized', ...],
  version: '0.16'
});

zoomSdk.addEventListener('onMeeting', (event) => {
  console.log('Meeting event:', event);
});
```
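
One way to satisfy both rules (list every event, subscribe only after `config()`) is to derive `capabilities` from the handlers themselves. The sketch below uses a hypothetical `configureAndSubscribe` helper that is not part of the SDK; `sdk` stands for the imported `zoomSdk` instance.

```javascript
// Hypothetical helper (not an SDK API). `handlers` maps event names to callbacks.
async function configureAndSubscribe(sdk, handlers, extraCapabilities = []) {
  const eventNames = Object.keys(handlers);

  // Every subscribed event ends up in `capabilities`; the Set drops duplicates.
  const configResponse = await sdk.config({
    capabilities: [...new Set([...eventNames, ...extraCapabilities])],
    version: '0.16'
  });

  // Reached only if config() resolved, so nothing is registered on failure.
  for (const name of eventNames) {
    sdk.addEventListener(name, handlers[name]);
  }
  return configResponse;
}
```

Call it as `await configureAndSubscribe(zoomSdk, { onMeeting: (event) => console.log(event) })`, passing any non-event capabilities as the third argument.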

## Meeting Events

### onMeeting

Meeting lifecycle changes (start, end, etc.).

```javascript
zoomSdk.addEventListener('onMeeting', (event) => {
  // event: { action: 'started' | 'ended' | ... }
});
```
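
Because the list of `action` values is open-ended, a handler should tolerate values it does not recognize. A minimal sketch, where `watchMeetingLifecycle`, `onStart`, and `onEnd` are hypothetical names:

```javascript
// Hypothetical helper: routes onMeeting actions to app-supplied callbacks.
function watchMeetingLifecycle(sdk, { onStart, onEnd }) {
  sdk.addEventListener('onMeeting', (event) => {
    switch (event.action) {
      case 'started':
        onStart(event);
        break;
      case 'ended':
        onEnd(event);
        break;
      default:
        // Log other actions instead of treating them as errors.
        console.log('Unhandled onMeeting action:', event.action);
    }
  });
}
```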

### onParticipantChange

Participants join or leave.

```javascript
zoomSdk.addEventListener('onParticipantChange', (event) => {
  const { participants, action } = event;
  // action: 'join' | 'leave'
  // participants: [{ participantId, screenName, role }]
});
```

### onActiveSpeakerChange

Active speaker changes.

```javascript
zoomSdk.addEventListener('onActiveSpeakerChange', (event) => {
  const { participantId, screenName } = event;
});
```
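
To avoid redundant UI updates, a listener can skip events that name the speaker it already shows. A minimal sketch, assuming the payload fields above; `trackActiveSpeaker` and `onChange` are hypothetical.

```javascript
// Hypothetical helper: calls onChange only when the speaker's ID differs.
function trackActiveSpeaker(sdk, onChange) {
  let currentId = null;
  sdk.addEventListener('onActiveSpeakerChange', ({ participantId, screenName }) => {
    if (participantId === currentId) return; // same speaker, nothing to update
    currentId = participantId;
    onChange({ participantId, screenName });
  });
}
```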

### onBreakoutRoomChange

A user moves between breakout rooms.

```javascript
zoomSdk.addEventListener('onBreakoutRoomChange', (event) => {
  // Re-fetch the meeting UUID and app state for the new room
});
```
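
The re-fetch is asynchronous, so two quick room changes can resolve out of order. This sketch guards against that with a request counter; `refreshOnRoomChange`, `fetchRoomState`, and `applyRoomState` are hypothetical app functions.

```javascript
// Hypothetical helper. `fetchRoomState` returns a promise for the current room's state.
function refreshOnRoomChange(sdk, fetchRoomState, applyRoomState) {
  let latestRequest = 0;
  sdk.addEventListener('onBreakoutRoomChange', async () => {
    const request = ++latestRequest;
    try {
      const state = await fetchRoomState();
      // Discard the result if a newer room change started in the meantime.
      if (request === latestRequest) applyRoomState(state);
    } catch (err) {
      console.error('Failed to refresh room state:', err);
    }
  });
}
```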

## User Events

### onMyUserContextChange

The current user's context changes (role, screen name, mute status, etc.).

```javascript
zoomSdk.addEventListener('onMyUserContextChange', (event) => {
  const { role, screenName } = event;
});
```
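
Since a role can change mid-meeting, role-gated UI should be recomputed on each event. In this sketch the role strings `'host'` and `'coHost'` are assumptions to verify against the SDK docs, and `watchHostControls` and `setControlsVisible` are hypothetical.

```javascript
// Assumed role values; confirm the exact strings for your SDK version.
const PRIVILEGED_ROLES = new Set(['host', 'coHost']);

// Hypothetical helper: shows or hides host-only controls as the role changes.
function watchHostControls(sdk, setControlsVisible) {
  sdk.addEventListener('onMyUserContextChange', ({ role }) => {
    setControlsVisible(PRIVILEGED_ROLES.has(role));
  });
}
```

Hiding controls is only a UI convenience; enforce permissions on the backend as well.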

### onMyMediaChange

The current user's audio or video status changes.

```javascript
zoomSdk.addEventListener('onMyMediaChange', (event) => {
  const { audio, video } = event;
  // audio: { muted: true/false }
  // video: { started: true/false }
});
```
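
A minimal sketch of merging each event into local state. `applyMediaChange` and the `muted`/`videoStarted` state fields are hypothetical.

```javascript
// Hypothetical reducer.
function applyMediaChange(state, { audio, video }) {
  return {
    // `??` keeps an explicit `false` and falls back only on null or undefined.
    muted: audio?.muted ?? state.muted,
    videoStarted: video?.started ?? state.videoStarted
  };
}
```

Inside the listener, call `mediaState = applyMediaChange(mediaState, event)`.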

## App Events

### onShareApp

App sharing status changes.

```javascript
zoomSdk.addEventListener('onShareApp', (event) => {
  const { isShared } = event;
});
```

### onAppPopout

App is popped out into a separate window or docked back.

```javascript
zoomSdk.addEventListener('onAppPopout', (event) => {
  const { isPopout } = event;
});
```
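
`onShareApp` and `onAppPopout` both affect how the app is displayed, so they can feed one state object. A minimal sketch, using the `isShared` and `isPopout` fields above; `watchDisplayState` and `render` are hypothetical.

```javascript
// Hypothetical helper: re-renders whenever sharing or popout status changes.
function watchDisplayState(sdk, render) {
  let state = { isShared: false, isPopout: false };

  const update = (patch) => {
    state = { ...state, ...patch }; // new object, other field preserved
    render(state);
  };

  sdk.addEventListener('onShareApp', ({ isShared }) => update({ isShared }));
  sdk.addEventListener('onAppPopout', ({ isPopout }) => update({ isPopout }));
}
```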

### onRunningContextChange

Running context changes (e.g., a meeting starts while the app is open in the main client).

```javascript
zoomSdk.addEventListener('onRunningContextChange', (event) => {
  const { runningContext } = event;
});
```
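
A lookup table keeps context-to-view routing in one place. The context strings `'inMeeting'` and `'inMainClient'` are assumptions to check against the SDK docs, and the view names and `viewForContext` are hypothetical.

```javascript
// Assumed runningContext values mapped to hypothetical view names.
const VIEWS_BY_CONTEXT = new Map([
  ['inMeeting', 'meetingView'],
  ['inMainClient', 'homeView']
]);

// Falls back to a default view for contexts the app does not handle.
function viewForContext(runningContext) {
  return VIEWS_BY_CONTEXT.get(runningContext) ?? 'unsupportedView';
}
```

The listener then passes `viewForContext(event.runningContext)` to the app's router.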

## Authorization Events

### onAuthorized

In-Client OAuth authorization completes.

```javascript
zoomSdk.addEventListener('onAuthorized', (event) => {
  const { code, state } = event;
  // Verify state, then send code to your backend for the token exchange
});
```
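
In OAuth 2.0, `state` lets the app confirm that a response belongs to a request it started. This sketch compares it with the value saved when authorization began, then forwards `code`. The `/api/auth/token` endpoint, `expectedState`, and `handleAuthorized` are hypothetical.

```javascript
// Hypothetical handler. `fetchFn` defaults to the global fetch.
async function handleAuthorized({ code, state }, expectedState, fetchFn = fetch) {
  // Reject responses that do not match the request this app started.
  if (!expectedState || state !== expectedState) {
    throw new Error('OAuth state mismatch');
  }

  // Hypothetical backend route that performs the token exchange.
  const response = await fetchFn('/api/auth/token', {
    method: 'POST',
    headers: { 'Content-Type': 'application/json' },
    body: JSON.stringify({ code })
  });
  if (!response.ok) {
    throw new Error(`Token exchange failed: ${response.status}`);
  }
}
```

Exchanging the code on the backend keeps the client secret out of the app's frontend code.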

## Communication Events

### onConnect

Another instance of the app connects.

```javascript
zoomSdk.addEventListener('onConnect', (event) => {
  console.log('Other instance connected');
});
```
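
Outgoing messages can be queued until `onConnect` fires. `createOutbox` is hypothetical, and `send` stands for whatever function delivers a message to the other instance.

```javascript
// Hypothetical helper: buffers messages until onConnect, then sends directly.
function createOutbox(sdk, send) {
  const pending = [];
  let connected = false;

  sdk.addEventListener('onConnect', () => {
    connected = true;
    // Flush in the order the messages were queued.
    for (const message of pending.splice(0)) send(message);
  });

  return (message) => {
    if (connected) send(message);
    else pending.push(message);
  };
}
```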

### onMessage

A message arrives from a connected app instance.

```javascript
zoomSdk.addEventListener('onMessage', (event) => {
  // Assumes the sender serialized the payload as a JSON string
  const data = JSON.parse(event.payload);
});
```
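
`JSON.parse` throws on malformed input, so a defensive decoder keeps one bad message from breaking the handler. `decodePayload` is hypothetical.

```javascript
// Hypothetical helper: returns the decoded payload, or null if it is invalid JSON.
function decodePayload(payload) {
  try {
    return JSON.parse(payload);
  } catch (err) {
    console.warn('Ignoring malformed message:', err.message);
    return null;
  }
}
```

In the listener, call `decodePayload(event.payload)` and return early when the result is `null`.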

## Collaborate Events

### onCollaborateChange

Collaborate mode state changes.

```javascript
zoomSdk.addEventListener('onCollaborateChange', (event) => {
  console.log('Collaborate state:', event);
});
```

## Layers Events

### onRenderedAppOpened

The immersive or camera rendering context opens.

```javascript
zoomSdk.addEventListener('onRenderedAppOpened', (event) => {
  console.log('Rendering context ready');
});
```
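
When code must wait for the rendering context before continuing, a one-shot promise is often easier to sequence than a long-lived listener. A minimal sketch with a hypothetical `waitForEvent` helper (no timeout handling):

```javascript
// Hypothetical helper: resolves on the next occurrence of `eventName`.
function waitForEvent(sdk, eventName) {
  return new Promise((resolve) => {
    const handler = (event) => {
      sdk.removeEventListener(eventName, handler); // listen only once
      resolve(event);
    };
    sdk.addEventListener(eventName, handler);
  });
}
```

Create the promise with `waitForEvent(zoomSdk, 'onRenderedAppOpened')` before opening the rendering context, then `await` it, so an early event is not missed.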

## Reaction Events

### onReaction

A participant sends a reaction.

```javascript
zoomSdk.addEventListener('onReaction', (event) => {
  const { participantId, reaction } = event;
});
```

## Removing Listeners

```javascript
const handler = (event) => { ... };
zoomSdk.addEventListener('onMeeting', handler);

// Later, remove it
zoomSdk.removeEventListener('onMeeting', handler);
```
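
With several listeners, returning a single cleanup function keeps each handler reference paired with its event name. A minimal sketch; `subscribeAll` is a hypothetical helper, not an SDK API.

```javascript
// Hypothetical helper: registers all handlers and returns an unsubscribe function.
function subscribeAll(sdk, handlers) {
  // Snapshot the pairs so cleanup uses the exact references that were registered.
  const entries = Object.entries(handlers);
  for (const [name, handler] of entries) {
    sdk.addEventListener(name, handler);
  }
  return () => {
    for (const [name, handler] of entries) {
      sdk.removeEventListener(name, handler);
    }
  };
}
```

Store the result of `subscribeAll(zoomSdk, { onMeeting: handler })` and call it when the view that owns the listeners is torn down.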

## Resources

- **Events reference**: https://appssdk.zoom.us/
