# Zoom Apps SDK - Layers API Reference

Build immersive video layouts and camera overlays using the Layers API.

## Overview

The Layers API (v1.5) provides rendering modes for custom visual experiences. It requires Zoom Client v5.10.6+; some features need a later client (see [Version History](#version-history)).

| Mode | Description | Use Case |
|------|-------------|----------|
| **Team** (`immersive` + `person` cutout) | Canvas with background-removed participant cutouts | Podcast, talk show, classroom |
| **Presentation** (`immersive` + `rectangle` cutout) | Canvas with full-width participant video tiles | Presentations, branded meetings |
| **Camera** | Overlay on the user's own camera feed, using off-screen rendering (OSR) | Branding, name tags, effects |
| **Controller** | Sidebar app that coordinates Layers modes | Required for all modes above |

> **Note:** When using the Layers API, your app is categorized as an "Immersive App" on the Marketplace.

## Required Capabilities

```javascript
await zoomSdk.config({
  capabilities: [
    'getRunningContext',
    'runRenderingContext', 'closeRenderingContext',
    'drawParticipant', 'clearParticipant',
    'drawImage', 'clearImage',
    'drawWebView', 'clearWebView',
    'postMessage', 'onMessage',
    'sendAppInvitationToAllParticipants',
    'onMyMediaChange',
    'onRenderedAppOpened'
  ],
  version: '0.16'
});
```

> **Gotcha:** The official guide lists `clearWebview` (lowercase 'v') in one config example. Use `clearWebView` (camelCase) to match the actual method name.

## Types

### PixelValue

All position/size parameters accept three formats:

```typescript
type PixelValue = `${string}px` | `${string}%` | number;
```

| Format | Example | Meaning |
|--------|---------|---------|
| `"Npx"` | `"100px"` | CSS reference pixels |
| `"N%"` | `"50%"` | Percentage of container/view |
| `number` | `1280` | Raw physical pixels |
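
To compare the three formats in one unit, the sketch below resolves a `PixelValue` to physical pixels. `toPhysicalPixels`, `containerPx`, and `dpr` are hypothetical names, not SDK APIs. It assumes one CSS pixel equals `dpr` physical pixels and that the container size is given in physical pixels.

```javascript
// Hypothetical helper (not part of the SDK): resolve a PixelValue to physical pixels.
// Assumption: 1 CSS pixel = `dpr` physical pixels; `containerPx` is in physical pixels.
function toPhysicalPixels(value, containerPx, dpr = 1) {
  if (typeof value === 'number') return value; // raw numbers are already physical

  const match = /^(-?\d+(?:\.\d+)?)(px|%)$/.exec(value);
  if (!match) throw new TypeError(`Invalid PixelValue: ${value}`);

  const amount = Number(match[1]);
  return match[2] === 'px'
    ? amount * dpr                    // CSS pixels scale with the display ratio
    : (amount / 100) * containerPx;   // percentages scale with the container
}
```

Under these assumptions, `"100px"` and `100` differ on a 2x display: the first resolves to 200 physical pixels, the second to 100.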

### ParticipantCutoutShape

```typescript
type ParticipantCutoutShape =
  | "person"             // v5.9.3+  — Cut out background (AI segmentation)
  | "standard"           // v5.11.3+ — Full uncropped video (squared corners)
  | "rectangle"          // v5.11.0+ — Rounded rectangle (30px radius)
  | "circle"             // v5.11.3+ — Circle
  | "square"             // v5.11.3+ — Square (30px radius)
  | "verticalRectangle"  // v5.11.3+ — Vertical rectangle (30px radius)
```

All shapes have 30px rounded corners except `"standard"` which has squared corners.

### RenderingContextView

```typescript
type RenderingContextView = "immersive" | "camera";
```

## Lifecycle

### Starting a Rendering Context

```javascript
// Team mode (person cutout — removes backgrounds)
await zoomSdk.runRenderingContext({
  view: 'immersive',
  defaultCutout: 'person'
});

// Presentation mode (rectangle cutout — keeps backgrounds)
await zoomSdk.runRenderingContext({
  view: 'immersive',
  defaultCutout: 'rectangle'
});

// Camera mode (affects only your video stream)
await zoomSdk.runRenderingContext({ view: 'camera' });
```

**`runRenderingContext(options)`:**
- `view` (required): `"immersive"` | `"camera"`
- `defaultCutout` (optional): Sets the default cutout shape for all `drawParticipant()` calls in this context

### Running Context Values

| Context | Meaning |
|---------|---------|
| `inMeeting` | Default sidebar panel |
| `inImmersive` | Running in immersive mode (team or presentation) |
| `inCamera` | Running as virtual camera (off-screen rendering) |

```javascript
const { runningContext } = await zoomSdk.getRunningContext();
// runningContext changes automatically when runRenderingContext() is called
```
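
Because the sidebar and the rendered view are separate instances of the same app, startup code usually branches on the running context. A minimal sketch, where `bootstrap` and the three `render*` callbacks are hypothetical names supplied by your app:

```javascript
// Hypothetical entry point: pick the UI that matches this instance's running context.
// renderSidebar, renderImmersive, and renderCamera are assumed app-provided callbacks.
function bootstrap(runningContext, { renderSidebar, renderImmersive, renderCamera }) {
  switch (runningContext) {
    case 'inMeeting':
      return renderSidebar();    // controller UI in the sidebar panel
    case 'inImmersive':
      return renderImmersive();  // team or presentation canvas
    case 'inCamera':
      return renderCamera();     // off-screen camera overlay
    default:
      throw new Error(`Unhandled running context: ${runningContext}`);
  }
}
```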

### Updating Content

To move, resize, or adjust a drawn element: clear it first, then redraw.

```javascript
// Move a participant
await zoomSdk.clearParticipant({ participantUUID: uuid });
await zoomSdk.drawParticipant({ participantUUID: uuid, x: 100, y: 200, width: 640, height: 480, zIndex: 1 });
```

> There is no in-place update; always clear, then redraw.
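
A redraw that omits a parameter falls back to that parameter's default, so it helps to remember the last options used for each participant. The sketch below wraps clear + redraw in a hypothetical `updateParticipant` helper; the `layout` map is an assumption of this example, and `sdk` stands for `zoomSdk`.

```javascript
// Hypothetical helper: merge `changes` into the last known options, then clear + redraw.
// `layout` is an app-owned Map of participantUUID -> last drawParticipant options.
async function updateParticipant(sdk, layout, participantUUID, changes) {
  const next = { ...layout.get(participantUUID), ...changes, participantUUID };

  // Only clear participants this helper has drawn before
  if (layout.has(participantUUID)) {
    await sdk.clearParticipant({ participantUUID });
  }
  await sdk.drawParticipant(next);

  layout.set(participantUUID, next);
  return next;
}
```

For example, `updateParticipant(zoomSdk, layout, uuid, { x: 300 })` moves a participant horizontally while keeping its size and `zIndex`.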

### Closing

```javascript
await zoomSdk.closeRenderingContext();
// Returns app to sidebar, runningContext becomes "inMeeting"
```

### Constraints

- Only a **meeting host** can set the rendering context to immersive
- Only **one immersive context** can exist at a time (a second attempt fails with an error)
- **Camera mode and Presentation mode can run simultaneously**
- The host must call `sendAppInvitationToAllParticipants` to move other participants into the immersive view
- If the `aomhost` package still needs to be downloaded, `runRenderingContext` returns a non-success response
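
These constraints suggest an order of operations for the host: check the role, start the context, and invite participants only if the start succeeded. A minimal sketch; `startImmersive`, the `isHost` flag and the `isSuccess` check are hypothetical.

```javascript
// Hypothetical host flow. `sdk` stands for zoomSdk; `isHost` and `isSuccess` are supplied by your app.
async function startImmersive(sdk, { isHost, isSuccess, defaultCutout = 'person' }) {
  if (!isHost) throw new Error('Only the meeting host can start immersive mode');

  const response = await sdk.runRenderingContext({ view: 'immersive', defaultCutout });

  if (!isSuccess(response)) {
    return false; // for example, the aomhost package needs download
  }

  await sdk.sendAppInvitationToAllParticipants();
  return true;
}
```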

## Drawing Methods

### drawParticipant

Position a participant's video feed on the canvas.

```typescript
drawParticipant(options: DrawParticipantOptions): Promise<GeneralMessageResponse>
```

| Parameter | Type | Default | Description |
|-----------|------|---------|-------------|
| `participantUUID` | `string` | — | Meeting-specific participant identifier |
| ~~`participantId`~~ | ~~`string`~~ | — | **DEPRECATED** — use `participantUUID` |
| `x` | `PixelValue` | `"0px"` | Horizontal position |
| `y` | `PixelValue` | `"0px"` | Vertical position |
| `width` | `PixelValue` | `"100%"` | Width (aspect ratio maintained) |
| `height` | `PixelValue` | `"100%"` | Height (aspect ratio maintained) |
| `zIndex` | `number` | `1` | Stacking order (higher = on top) |
| `cutout` | `ParticipantCutoutShape` | context default | Cutout behavior (v5.9.3+) |
| `cameraModeMirroring` | `boolean` | `false` | Mirror video in camera mode (v5.13.5+) |

**Mode differences:**
- **Immersive:** Can draw any participant
- **Camera:** Can draw only the current user (self)

```javascript
// Immersive — draw any participant with person cutout
await zoomSdk.drawParticipant({
  participantUUID: 'uuid-from-getMeetingParticipants',
  x: 40, y: 100,
  width: 580, height: 500,
  zIndex: 1,
  cutout: 'person'
});

// Camera — draw self with mirroring
await zoomSdk.drawParticipant({
  participantUUID: myUUID,
  x: 0, y: 0,
  width: 1280, height: 720,
  zIndex: 1,
  cameraModeMirroring: true  // v5.13.5+
});
```
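
Since the aspect ratio is maintained, a video may not fill the box you request. The sketch below computes the largest centered rectangle that fits a box, which you can pass to `drawParticipant()` directly. `fitInBox` is a hypothetical helper using "contain"-style fitting; it is not a description of how the client positions video internally.

```javascript
// Hypothetical helper: largest rectangle with the video's aspect ratio, centered in `box`.
// Assumption: all values are plain numbers in the same pixel unit.
function fitInBox(box, videoWidth, videoHeight) {
  const scale = Math.min(box.width / videoWidth, box.height / videoHeight);
  const width = Math.round(videoWidth * scale);
  const height = Math.round(videoHeight * scale);
  return {
    x: box.x + Math.round((box.width - width) / 2),
    y: box.y + Math.round((box.height - height) / 2),
    width,
    height
  };
}
```

For a 1280×720 source in the 580×500 box at (40, 100), this yields a 580×326 rectangle at (40, 187).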

### drawImage

Draw static images (backgrounds, overlays, borders).

```typescript
drawImage(options: DrawImageOptions): Promise<DrawImageResponse>
```

| Parameter | Type | Default | Description |
|-----------|------|---------|-------------|
| `imageData` | `ImageData` | — | **Required.** Standard JS ImageData object (width, height, pixel bytes) |
| `x` | `PixelValue` | `"0px"` | Horizontal position |
| `y` | `PixelValue` | `"0px"` | Vertical position |
| `zIndex` | `number` | `1` | Stacking order |

**Returns:** `{ imageId: string }` — use this ID with `clearImage()`.

> **Important:** `imageData` is a standard JavaScript `ImageData` object (from `canvas.getImageData()`), NOT a base64 data URL.

```javascript
const canvas = document.createElement('canvas');
canvas.width = 1280;
canvas.height = 720;
const ctx = canvas.getContext('2d');
// ... draw on canvas ...
const imageData = ctx.getImageData(0, 0, canvas.width, canvas.height);

const { imageId } = await zoomSdk.drawImage({
  imageData,
  x: 0, y: 0,
  zIndex: 0
});
```

#### HiDPI Constraints

`drawImage()` does **not** directly support HiDPI image sizes. For HiDPI/Retina:

1. Draw to the canvas using the scaling ratio (`window.devicePixelRatio`)
2. Divide the x/y coordinates by the ratio before passing them to `drawImage`
3. Keep the ratio applied to the width and height of the `ImageData`
4. For full-screen images, you may need to **tile** the screen with several smaller images

```javascript
const dpr = window.devicePixelRatio || 1;
const canvas = document.createElement('canvas');
canvas.width = 1280 * dpr;
canvas.height = 720 * dpr;
const ctx = canvas.getContext('2d');
ctx.scale(dpr, dpr);
// ... draw at logical pixels ...
const imageData = ctx.getImageData(0, 0, canvas.width, canvas.height);

await zoomSdk.drawImage({
  imageData,
  x: 0, y: 0,
  zIndex: 0
});
```
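
One way to tile a full-screen image is to slice the scaled canvas into smaller `ImageData` pieces and divide each tile's position by the ratio. In this sketch, `computeTiles`, `drawTiled`, and the 512px tile size are hypothetical (the size is not a documented limit), and passing positions as `"Npx"` CSS pixels is an assumption.

```javascript
// Hypothetical helper: split a physical-pixel area into tiles.
// sx/sy/sw/sh are physical pixels on the canvas; x/y have the ratio divided out.
function computeTiles(physicalWidth, physicalHeight, dpr, tileSize = 512) {
  const tiles = [];
  for (let sy = 0; sy < physicalHeight; sy += tileSize) {
    for (let sx = 0; sx < physicalWidth; sx += tileSize) {
      tiles.push({
        sx,
        sy,
        sw: Math.min(tileSize, physicalWidth - sx),   // edge tiles may be narrower
        sh: Math.min(tileSize, physicalHeight - sy),  // edge tiles may be shorter
        x: sx / dpr,
        y: sy / dpr
      });
    }
  }
  return tiles;
}

// Draw every tile and return the imageIds for later clearImage() calls.
async function drawTiled(sdk, ctx, dpr, zIndex = 0) {
  const { width, height } = ctx.canvas;
  const imageIds = [];
  for (const tile of computeTiles(width, height, dpr)) {
    // getImageData ignores ctx.scale(), so it reads physical canvas pixels
    const imageData = ctx.getImageData(tile.sx, tile.sy, tile.sw, tile.sh);
    // Assumption: positions are passed as CSS pixels
    const { imageId } = await sdk.drawImage({
      imageData,
      x: `${tile.x}px`,
      y: `${tile.y}px`,
      zIndex
    });
    imageIds.push(imageId);
  }
  return imageIds;
}
```

A 1280×720 layout at `dpr = 2` is a 2560×1440 canvas, which this sketch splits into 15 tiles (5 columns, 3 rows).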

### drawWebView

Position the app's OSR (Off-Screen Rendering) webview within the Layers canvas.

```typescript
drawWebView(options: DrawWebViewOptions): Promise<GeneralMessageResponse>
```

| Parameter | Type | Default | Description |
|-----------|------|---------|-------------|
| `x` | `PixelValue` | `0` | Horizontal position in OSR target area |
| `y` | `PixelValue` | `0` | Vertical position in OSR target area |
| `width` | `PixelValue` | full rendering width | Width in OSR target area |
| `height` | `PixelValue` | full rendering height | Height in OSR target area |
| `zIndex` | `number` | `1` | Stacking order |

> **⚠ Documentation inconsistency:** The official Zoom guides show a `webviewId` parameter in examples, but the TypeDoc type definition (v0.16.36) does **not** include it. Since there is only one webview per app, this parameter may be vestigial. If in doubt, omit it.

**What the webview renders:** Your app's home URL as configured in `zoomSdk.config()`. It's an off-screen rendering of your app — not a configurable URL.

**Only one webview per rendering context.** There is no multi-webview support.

```javascript
// Full-screen webview in camera mode
const config = await zoomSdk.config({ /* ... */ });
await zoomSdk.runRenderingContext({ view: 'camera' });
// CEF may not be ready yet; see "Camera Mode: CEF Race Condition" before drawing

await zoomSdk.drawWebView({
  x: 0,
  y: 0,
  width: config.media.renderTarget.width,   // Default: 1280
  height: config.media.renderTarget.height,  // Default: 720
  zIndex: 2
});
```

```javascript
// Partial webview overlay (bottom third of camera)
await zoomSdk.drawWebView({
  x: 0,
  y: 480,
  width: 1280,
  height: 240,
  zIndex: 2
});
```
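
The hard-coded values above only cover the bottom third when the render target is 1280×720. A minimal sketch that derives the same band from `config.media.renderTarget`; `bottomBand` and its `fraction` parameter are hypothetical names.

```javascript
// Hypothetical helper: drawWebView options for a full-width band at the bottom of the frame.
function bottomBand(renderTarget, fraction = 1 / 3, zIndex = 2) {
  const height = Math.round(renderTarget.height * fraction);
  return {
    x: 0,
    y: renderTarget.height - height, // anchor the band to the bottom edge
    width: renderTarget.width,
    height,
    zIndex
  };
}
```

Call it as `await zoomSdk.drawWebView(bottomBand(config.media.renderTarget))`; for 1280×720 it reproduces `y: 480, height: 240`.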

#### Webview Communication

The sidebar app and the camera/immersive app are separate instances. Use `postMessage()` and `onMessage` to communicate between them:

```javascript
// Sidebar instance → Camera instance (no connect() required)
zoomSdk.postMessage({ command: 'update-overlay', text: 'Q&A Time' });

// Camera instance listens
zoomSdk.addEventListener('onMessage', (eventInfo) => {
  if (eventInfo.command === 'update-overlay') {
    document.getElementById('overlay-text').textContent = eventInfo.text;
  }
});
```

> **Note:** `connect()` is NOT required for app-to-app messaging in Layers. `postMessage` works between instances of the same app.

### Clearing

```javascript
// Clear participant (use participantUUID, not the deprecated participantId)
await zoomSdk.clearParticipant({ participantUUID: 'uuid' });

// Clear image (use imageId from drawImage response)
await zoomSdk.clearImage({ imageId: 'id-from-drawImage' });

// Clear webview (hides it — app continues running)
await zoomSdk.clearWebView();
// Note: TypeDoc v0.16.36 shows no parameters.
// Guide examples show { webviewId: "xxx" } but this may be outdated.
```
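
Participants and images are cleared one at a time by identifier, so an app that resets its layout needs to remember what it drew. The sketch below tracks drawn elements in a hypothetical `LayerTracker` class (not part of the SDK) and assumes the parameterless `clearWebView()` form.

```javascript
// Hypothetical wrapper: records drawn elements so they can all be cleared later.
class LayerTracker {
  constructor(sdk) {
    this.sdk = sdk; // zoomSdk
    this.participants = new Set();
    this.images = new Set();
    this.webViewVisible = false;
  }

  async drawParticipant(options) {
    await this.sdk.drawParticipant(options);
    this.participants.add(options.participantUUID);
  }

  async drawImage(options) {
    const { imageId } = await this.sdk.drawImage(options);
    this.images.add(imageId);
    return imageId;
  }

  async drawWebView(options) {
    await this.sdk.drawWebView(options);
    this.webViewVisible = true;
  }

  // Clear everything recorded so far, then reset the records
  async clearAll() {
    for (const participantUUID of this.participants) {
      await this.sdk.clearParticipant({ participantUUID });
    }
    for (const imageId of this.images) {
      await this.sdk.clearImage({ imageId });
    }
    if (this.webViewVisible) {
      await this.sdk.clearWebView(); // assumption: no parameters, per TypeDoc v0.16.36
    }
    this.participants.clear();
    this.images.clear();
    this.webViewVisible = false;
  }
}
```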

## Coordinate System

- **Origin:** Top-left corner (0, 0)
- **X:** Increases rightward
- **Y:** Increases downward
- **Units:** PixelValue — supports `"Npx"`, `"N%"`, or raw `number`

### Immersive Mode

- Coordinates are CSS pixels relative to the meeting canvas
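- The canvas scales with the meeting window, but the app must still reposition drawn elements on resize (see [Window Resize](#window-resize-immersive-only))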

### Camera Mode

- Coordinates are raw pixels relative to `renderTarget` dimensions
- Default renderTarget: 1280×720 (configurable)
- Access via: `config.media.renderTarget.width` / `.height`

```javascript
const config = await zoomSdk.config({ /* ... */ });
const rtWidth = config.media.renderTarget.width;   // e.g. 1280
const rtHeight = config.media.renderTarget.height;  // e.g. 720
```
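
Because the render target is configurable, a layout designed at 1280×720 may need rescaling. A minimal sketch, where `scaleToRenderTarget` and the `design` size are assumptions of this example; it scales each axis independently, so it keeps proportions only when both sizes share an aspect ratio.

```javascript
// Hypothetical helper: map a rectangle from design coordinates to renderTarget pixels.
// Assumption: the layout was authored against the default 1280x720 target.
function scaleToRenderTarget(rect, renderTarget, design = { width: 1280, height: 720 }) {
  const scaleX = renderTarget.width / design.width;
  const scaleY = renderTarget.height / design.height;
  return {
    x: Math.round(rect.x * scaleX),
    y: Math.round(rect.y * scaleY),
    width: Math.round(rect.width * scaleX),
    height: Math.round(rect.height * scaleY)
  };
}
```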

## Z-Index Layering

```
zIndex: 2+  ─  WebViews, interactive overlays (top)
zIndex: 1   ─  Participant videos
zIndex: 0   ─  Background images (bottom)
```

Higher zIndex values render on top. All three element types (participant, image, webview) share the same z-index space and can overlap.

## Events

### onRenderedAppOpened

Fires when the rendering context is ready. In camera mode, this is the best signal that CEF (Chromium Embedded Framework) has initialized.

```javascript
zoomSdk.addEventListener('onRenderedAppOpened', () => {
  // Safe to call drawParticipant, drawImage, drawWebView
});
```

### onMyMediaChange

Fires when the user's video changes (camera switch, "Original ratio" toggle, "HD" toggle). The event carries the source video's dimensions in device pixels.

```javascript
zoomSdk.addEventListener('onMyMediaChange', (event) => {
  // event.media.video.width / height — device pixels of source video
  // Redraw your layout if needed
});
```
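
A camera switch does not always change the video size, so a handler can skip redraws when the dimensions are unchanged. In this sketch, `createMediaChangeHandler` and `redraw` are hypothetical, and it assumes some events may arrive without video dimensions.

```javascript
// Hypothetical factory: returns a listener that redraws only when the video size changes.
function createMediaChangeHandler(redraw) {
  let lastSize = null;
  return (event) => {
    const video = event.media?.video;
    // Assumption: events without video dimensions can be ignored
    if (!video?.width || !video?.height) return;

    const size = `${video.width}x${video.height}`;
    if (size === lastSize) return; // same dimensions, layout is still valid
    lastSize = size;
    redraw(video.width, video.height);
  };
}
```

Register it with `zoomSdk.addEventListener('onMyMediaChange', createMediaChangeHandler(redraw))`.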

### Window Resize (Immersive Only)

When the Zoom meeting window is resized, the app must move and resize the participants and images it has drawn. This does not apply to Camera Mode, which draws to a fixed `renderTarget`.
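
Resize events arrive in bursts, so a debounced clear + redraw avoids flooding the SDK with calls. A minimal sketch for participants only: `createResizeHandler`, `computeLayout`, `getViewport`, and the 200 ms delay are hypothetical, and it assumes the standard DOM `resize` event fires in the immersive instance.

```javascript
// Hypothetical factory: returns a debounced resize listener.
// computeLayout(width, height) -> array of drawParticipant options (app-provided)
// getViewport() -> { width, height } of the current canvas (app-provided)
function createResizeHandler(sdk, computeLayout, getViewport, delayMs = 200) {
  let timer;
  let queue = Promise.resolve(); // serializes passes so clears and draws never interleave

  async function relayout() {
    const { width, height } = getViewport();
    for (const options of computeLayout(width, height)) {
      await sdk.clearParticipant({ participantUUID: options.participantUUID });
      await sdk.drawParticipant(options);
    }
  }

  return () => {
    clearTimeout(timer); // restart the wait on every event in the burst
    timer = setTimeout(() => {
      queue = queue.then(relayout).catch(console.error);
    }, delayMs);
  };
}
```

Attach it with `window.addEventListener('resize', createResizeHandler(zoomSdk, computeLayout, getViewport))`.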

## Immersive Mode vs Camera Mode

| Aspect | Immersive | Camera |
|--------|-----------|--------|
| Scope | Entire meeting view | User's camera only |
| drawParticipant | Any participant | Self only |
| drawImage | Yes | Yes |
| drawWebView | Yes | Yes |
| Who sees it | All participants | All see it on this user's feed |
| Browser engine | Standard WebView | CEF (Chromium Embedded Framework) |
| Rendering | On-screen | Off-screen (OSR) |
| Coordinate space | CSS pixels | Raw pixels (renderTarget) |
| Simultaneous | One immersive at a time | Can run with Presentation mode |

## Camera Mode: CEF Race Condition

Camera mode uses CEF, which takes time to initialize. Draw calls may fail if they are made before initialization finishes.

**Best approach: Listen for `onRenderedAppOpened`:**

```javascript
zoomSdk.addEventListener('onRenderedAppOpened', async () => {
  await zoomSdk.drawWebView({ x: 0, y: 0, width: 1280, height: 720, zIndex: 2 });
});
```

**Fallback: Retry with exponential backoff** (with the default 5 attempts, the waits are 200, 400, 800, and 1600 ms, or 3 seconds in total):

```javascript
async function drawWithRetry(drawFn, maxRetries = 5) {
  for (let i = 0; i < maxRetries; i++) {
    try {
      await drawFn();
      return;
    } catch (error) {
      if (i === maxRetries - 1) throw error;
      await new Promise(r => setTimeout(r, 200 * Math.pow(2, i)));
    }
  }
}
```

**Alternative: Check running context:**

```javascript
const { runningContext } = await zoomSdk.getRunningContext();
if (runningContext === 'inCamera') {
  // CEF is ready, safe to draw
}
```
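
The event and the retry fallback can be combined: subscribe before opening the context so the event cannot be missed, and stop waiting after a timeout. `openCameraAndWait` and the 3000 ms timeout are hypothetical, and the sketch assumes the instance that calls `runRenderingContext()` receives `onRenderedAppOpened`.

```javascript
// Hypothetical helper: resolves true if onRenderedAppOpened fired, false on timeout.
async function openCameraAndWait(sdk, timeoutMs = 3000) {
  // Subscribe first so an early event is not lost
  const ready = new Promise((resolve) => {
    const timer = setTimeout(() => resolve(false), timeoutMs);
    sdk.addEventListener('onRenderedAppOpened', () => {
      clearTimeout(timer);
      resolve(true);
    });
  });

  await sdk.runRenderingContext({ view: 'camera' });
  return ready;
}
```

If it resolves to `false`, wrap the first draw call in `drawWithRetry()` rather than assuming CEF is ready.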

## Performance Tips

- Use `requestAnimationFrame` for animations
- Minimize draw calls (batch updates when possible)
- Pre-render complex backgrounds to a single canvas and pass its `ImageData` to `drawImage()`
- Keep zIndex values low (0-10 range)
- Clear unused elements to free resources
- Test on lower-end hardware
- For full-screen images: tile the screen (HiDPI limitation)
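
The first two tips can be combined by coalescing updates so that each element is redrawn at most once per frame. `createDrawBatcher` is a hypothetical helper; the `schedule` parameter is an assumption that lets you pass `requestAnimationFrame` in the app.

```javascript
// Hypothetical batcher: keeps only the latest job per key and runs jobs once per frame.
function createDrawBatcher(schedule) {
  const pending = new Map(); // key (e.g. participantUUID) -> latest async job
  let scheduled = false;

  async function flush() {
    const jobs = [...pending.values()];
    pending.clear();
    for (const job of jobs) {
      try {
        await job();
      } catch (error) {
        console.error(error); // one failed draw should not block the rest
      }
    }
    // Jobs queued while flushing wait for the next frame
    if (pending.size > 0) schedule(flush);
    else scheduled = false;
  }

  return function enqueue(key, job) {
    pending.set(key, job); // replaces any earlier job for the same element
    if (!scheduled) {
      scheduled = true;
      schedule(flush);
    }
  };
}
```

Create it with `createDrawBatcher((cb) => requestAnimationFrame(cb))` and enqueue one clear + redraw job per element.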

## Example: Two-Person Podcast Layout

```javascript
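// Assumes an immersive context is already running, and that hostUUID and
// guestUUID are participantUUID values from getMeetingParticipants()

// Background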
const canvas = document.createElement('canvas');
canvas.width = 1280;
canvas.height = 720;
const ctx = canvas.getContext('2d');
const gradient = ctx.createLinearGradient(0, 0, 1280, 720);
gradient.addColorStop(0, '#1a1a2e');
gradient.addColorStop(1, '#16213e');
ctx.fillStyle = gradient;
ctx.fillRect(0, 0, 1280, 720);
const imageData = ctx.getImageData(0, 0, 1280, 720);

await zoomSdk.drawImage({ imageData, x: 0, y: 0, zIndex: 0 });

// Host (left) — person cutout removes background
await zoomSdk.drawParticipant({
  participantUUID: hostUUID,
  x: 40, y: 100, width: 580, height: 500,
  zIndex: 1, cutout: 'person'
});

// Guest (right)
await zoomSdk.drawParticipant({
  participantUUID: guestUUID,
  x: 660, y: 100, width: 580, height: 500,
  zIndex: 1, cutout: 'person'
});
```
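
The positions above follow from a 40px margin on both edges and between tiles: 40 + 580 + 40 + 580 + 40 = 1280. The sketch below generalizes that arithmetic to any number of speakers; `columnLayout` and its options are hypothetical names.

```javascript
// Hypothetical helper: equal-width columns separated by a fixed margin.
// Defaults mirror the two-person layout (1280 wide, 40px margin, y = 100, height = 500).
function columnLayout(uuids, { canvasWidth = 1280, margin = 40, y = 100, height = 500 } = {}) {
  // n columns need n + 1 margins (both edges plus the gaps between columns)
  const width = Math.floor((canvasWidth - margin * (uuids.length + 1)) / uuids.length);
  return uuids.map((participantUUID, i) => ({
    participantUUID,
    x: margin + i * (width + margin),
    y,
    width,
    height,
    zIndex: 1,
    cutout: 'person'
  }));
}
```

With `[hostUUID, guestUUID]` it returns `x: 40` and `x: 660` at width 580, matching the example; pass each entry to `drawParticipant()`.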

## Version History

| Feature | Client Version | SDK Version |
|---------|---------------|-------------|
| Core Layers API | 5.9.0 | 0.16 |
| `cutout: "person"` | 5.9.3 | 0.16 |
| `cutout: "rectangle"` | 5.11.0 | 0.16 |
| `cutout: "standard"`, `"circle"`, `"square"`, `"verticalRectangle"` | 5.11.3 | 0.16 |
| `drawWebView()` / `clearWebView()` | 5.10.6 | 0.16.11+ |
| Camera Mode | 5.13.1 | 0.16 |
| `cameraModeMirroring` | 5.13.5 | 0.16 |
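
To gate features on these client versions, compare the parts numerically; a plain string comparison would rank `"5.9.3"` above `"5.11.0"`. A minimal sketch: `supports` and the feature keys are hypothetical, and obtaining the client version string is left to your app.

```javascript
// Minimum client versions from this reference; the keys are hypothetical labels.
const MIN_CLIENT_VERSION = {
  personCutout: '5.9.3',
  webView: '5.10.6',
  rectangleCutout: '5.11.0',
  extraCutouts: '5.11.3',
  cameraMode: '5.13.1',
  cameraModeMirroring: '5.13.5'
};

// Hypothetical check. Assumption: clientVersion looks like "major.minor.patch[...]".
function supports(feature, clientVersion) {
  const toParts = (version) => version.split('.').map((part) => parseInt(part, 10));
  const actual = toParts(clientVersion);
  const required = toParts(MIN_CLIENT_VERSION[feature]);

  for (let i = 0; i < required.length; i++) {
    const diff = (actual[i] ?? 0) - required[i];
    if (diff !== 0) return diff > 0; // first differing part decides
  }
  return true; // all compared parts are equal
}
```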

## Resources

- **Layers API docs**: https://developers.zoom.us/docs/zoom-apps/guides/layers-api/
- **Using the API**: https://developers.zoom.us/docs/zoom-apps/guides/layers-using-api/
- **Manipulating UI**: https://developers.zoom.us/docs/zoom-apps/guides/layers-manipulating-ui/
- **Camera Mode docs**: https://developers.zoom.us/docs/zoom-apps/guides/camera-mode/
- **Sample app**: https://github.com/zoom/zoomapps-customlayout-js
- **SDK TypeDoc**: https://appssdk.zoom.us/classes/ZoomSdk.ZoomSdk.html
- **Immersive example**: [../examples/layers-immersive.md](../examples/layers-immersive.md)
- **Camera example**: [../examples/layers-camera.md](../examples/layers-camera.md)
