# Zoom Apps SDK - OAuth Reference

Zoom Apps support three OAuth flows: web-based redirect, In-Client, and third-party.

## Three OAuth Flows

| Flow | UX | When to Use |
|------|----|-------------|
| **Web-based redirect** | Opens browser, then redirects back | Initial install from Marketplace |
| **In-Client OAuth** | Popup inside Zoom, no redirect | Subsequent authorizations (best UX) |
| **Third-party OAuth** | External provider (Auth0, Google) | When your app needs non-Zoom auth |

## PKCE (Required for All Flows)

All Zoom Apps OAuth flows must use PKCE (Proof Key for Code Exchange). Generate a random verifier, then derive the challenge from its SHA-256 hash:

```javascript
const crypto = require('crypto');

// Generate PKCE pair
const verifier = crypto.randomBytes(32).toString('hex');
const challenge = crypto.createHash('sha256')
  .update(verifier)
  .digest('base64url');

// verifier: stored server-side (never exposed to client)
// challenge: sent with authorization request
```
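
To show why the verifier must stay secret, here is a minimal sketch of the S256 check an authorization server performs at token exchange, as defined in RFC 7636. It illustrates the standard and is not Zoom's implementation; `challengeFromVerifier` and `verifierMatches` are hypothetical names.

```javascript
const crypto = require('crypto');

// Hypothetical helper: S256 challenge = base64url(SHA-256(verifier)), unpadded
function challengeFromVerifier(verifier) {
  return crypto.createHash('sha256').update(verifier).digest('base64url');
}

// Hypothetical helper: re-derive the challenge from the submitted verifier
// and compare it with the challenge received in the authorization request
function verifierMatches(verifier, storedChallenge) {
  return challengeFromVerifier(verifier) === storedChallenge;
}
```

An attacker who intercepts the authorization code (and even the challenge) cannot feasibly invert the hash, so they cannot supply a matching verifier.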

## Flow 1: Web-Based OAuth (Initial Install)

```
User clicks "Add" in Marketplace
    |
    v
GET https://zoom.us/oauth/authorize
  ?client_id=YOUR_CLIENT_ID
  &response_type=code
  &redirect_uri=YOUR_REDIRECT_URI
  &code_challenge=CHALLENGE
  &code_challenge_method=S256
  &state=RANDOM_STATE
    |
    v
User authorizes -> Zoom redirects to YOUR_REDIRECT_URI?code=AUTH_CODE&state=STATE
    |
    v
Backend validates state, exchanges code for tokens
    |
    v
Backend gets deeplink, redirects user to Zoom client
```
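
The first request in the diagram above can be sketched as follows, assuming your backend builds the authorize URL and keeps `state` and `codeVerifier` in a server-side session object. `buildAuthorizeUrl` and its config fields are hypothetical names.

```javascript
const crypto = require('crypto');

// Hypothetical helper: prepares the session and returns the authorize URL
function buildAuthorizeUrl(session, { clientId, redirectUri }) {
  const verifier = crypto.randomBytes(32).toString('hex');
  const challenge = crypto.createHash('sha256').update(verifier).digest('base64url');
  const state = crypto.randomBytes(16).toString('hex');

  // Keep both values server-side for the redirect handler to read later
  session.codeVerifier = verifier;
  session.state = state;

  // URLSearchParams percent-encodes each value, including the redirect URI
  const url = new URL('https://zoom.us/oauth/authorize');
  url.search = new URLSearchParams({
    client_id: clientId,
    response_type: 'code',
    redirect_uri: redirectUri,
    code_challenge: challenge,
    code_challenge_method: 'S256',
    state
  }).toString();

  return url.toString();
}
```

An install route could then call `res.redirect(buildAuthorizeUrl(req.session, config))`. Only the challenge and state appear in the URL; the verifier stays in the session.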

### Server Route Handler

```javascript
app.get('/auth', async (req, res) => {
  const { code, state } = req.query;

  // Validate state (CSRF protection)
  if (state !== req.session.state) {
    return res.status(403).send('Invalid state');
  }

  // Exchange code for tokens
  const tokenResponse = await axios.post('https://zoom.us/oauth/token', null, {
    params: {
      grant_type: 'authorization_code',
      code,
      redirect_uri: process.env.ZOOM_APP_REDIRECT_URI,
      code_verifier: req.session.codeVerifier
    },
    headers: {
      'Authorization': 'Basic ' + Buffer.from(
        `${process.env.ZOOM_APP_CLIENT_ID}:${process.env.ZOOM_APP_CLIENT_SECRET}`
      ).toString('base64')
    }
  });

  const { access_token, refresh_token, expires_in } = tokenResponse.data;

  // Store tokens securely
  req.session.tokens = { access_token, refresh_token, expires_at: Date.now() + expires_in * 1000 };

  // Get deeplink to open app in Zoom
  const deeplink = await axios.post('https://api.zoom.us/v2/zoomapp/deeplink',
    { action: '' },
    { headers: { 'Authorization': `Bearer ${access_token}` } }
  );

  res.redirect(deeplink.data.deeplink);
});
```
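
The handler above leaves `state` in the session after checking it, so the same value stays valid for later requests. One possible hardening, sketched below with a hypothetical `consumeState` helper, makes the value single-use and compares it in constant time.

```javascript
const crypto = require('crypto');

// Hypothetical helper: returns true at most once per stored state value
function consumeState(session, receivedState) {
  const expected = session.state;
  delete session.state; // Discard it whether or not the check passes

  // Rejects missing values and repeated query params parsed as arrays
  if (typeof expected !== 'string' || typeof receivedState !== 'string') {
    return false;
  }

  const a = Buffer.from(expected);
  const b = Buffer.from(receivedState);

  // timingSafeEqual throws on unequal lengths, so check the length first
  return a.length === b.length && crypto.timingSafeEqual(a, b);
}
```

In the handler, the state check would become `if (!consumeState(req.session, state))`.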

## Flow 2: In-Client OAuth (Best UX)

Authorization happens inside the Zoom client, with no browser redirect:

```javascript
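// Frontend (ES module, so top-level await is available)
import zoomSdk from '@zoom/appssdk';

// Assumes zoomSdk.config() already ran with the authorize and onAuthorized capabilities

// The backend keeps the verifier and returns only the challenge and state
const { codeChallenge, state } = await fetch('/api/auth/challenge').then(r => r.json());

// Register the listener before calling authorize() so the event is not missed
zoomSdk.addEventListener('onAuthorized', async (event) => {
  // Forward the code to the backend, which exchanges it for tokens
  await fetch('/api/auth/token', {
    method: 'POST',
    headers: { 'Content-Type': 'application/json' },
    body: JSON.stringify({ code: event.code, state: event.state })
  });
});

await zoomSdk.authorize({ codeChallenge, state });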
```
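
The frontend above depends on two backend endpoints. A minimal sketch of their logic, assuming a server-side session object and an S256 challenge, might look like this. `createChallenge`, `completeAuthorization`, and the injected `exchangeCode` callback (which would call the token endpoint) are hypothetical names.

```javascript
const crypto = require('crypto');

// Hypothetical logic for GET /api/auth/challenge
function createChallenge(session) {
  session.codeVerifier = crypto.randomBytes(32).toString('hex');
  session.state = crypto.randomBytes(16).toString('hex');

  // Return only the values the frontend passes to zoomSdk.authorize()
  return {
    codeChallenge: crypto.createHash('sha256').update(session.codeVerifier).digest('base64url'),
    state: session.state
  };
}

// Hypothetical logic for POST /api/auth/token
// exchangeCode(code, verifier) is assumed to resolve to the token response body
async function completeAuthorization(session, { code, state }, exchangeCode) {
  if (!state || state !== session.state) {
    throw new Error('Invalid state');
  }

  // Clear the one-time values before the network call so they cannot be reused
  const verifier = session.codeVerifier;
  delete session.codeVerifier;
  delete session.state;

  const { access_token, refresh_token, expires_in } = await exchangeCode(code, verifier);
  session.tokens = { access_token, refresh_token, expires_at: Date.now() + expires_in * 1000 };
}
```

With this split, the verifier, client secret, and tokens never reach the frontend.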

See **[In-Client OAuth example](../examples/in-client-oauth.md)** for complete implementation.

## Token Exchange Endpoint

```
POST https://zoom.us/oauth/token

Headers:
  Authorization: Basic base64(CLIENT_ID:CLIENT_SECRET)

Parameters:
  grant_type=authorization_code
  code=AUTH_CODE
  redirect_uri=YOUR_REDIRECT_URI
  code_verifier=PKCE_VERIFIER
```

Response:
```json
{
  "access_token": "...",
  "token_type": "bearer",
  "refresh_token": "...",
  "expires_in": 3600,
  "scope": "zoomapp:inmeeting"
}
```
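
As a dependency-free sketch of the request and response above, the helpers below build the exchange request and convert the relative `expires_in` (seconds) into an absolute timestamp. They assume the parameters are sent in the query string, as in the axios examples on this page; `buildTokenRequest` and `toStoredTokens` are hypothetical names.

```javascript
// Hypothetical helper: returns the arguments for fetch(url, options)
function buildTokenRequest({ clientId, clientSecret, code, redirectUri, codeVerifier }) {
  const url = new URL('https://zoom.us/oauth/token');
  url.search = new URLSearchParams({
    grant_type: 'authorization_code',
    code,
    redirect_uri: redirectUri,
    code_verifier: codeVerifier
  }).toString();

  // HTTP Basic auth: base64(CLIENT_ID:CLIENT_SECRET)
  const credentials = Buffer.from(`${clientId}:${clientSecret}`).toString('base64');

  return {
    url: url.toString(),
    options: { method: 'POST', headers: { Authorization: `Basic ${credentials}` } }
  };
}

// Hypothetical helper: keeps the tokens and computes expires_at in milliseconds
function toStoredTokens({ access_token, refresh_token, expires_in }, now = Date.now()) {
  return { access_token, refresh_token, expires_at: now + expires_in * 1000 };
}
```

Storing an absolute `expires_at` lets later requests check expiry without knowing when the token was issued.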

## Token Refresh

Access tokens expire after 1 hour. Use the refresh token to request a new token pair:

```javascript
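const axios = require('axios');

// Exchange the current refresh token for a new access/refresh token pair
async function refreshTokens(refreshToken) {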
  const response = await axios.post('https://zoom.us/oauth/token', null, {
    params: {
      grant_type: 'refresh_token',
      refresh_token: refreshToken
    },
    headers: {
      'Authorization': 'Basic ' + Buffer.from(
        `${process.env.ZOOM_APP_CLIENT_ID}:${process.env.ZOOM_APP_CLIENT_SECRET}`
      ).toString('base64')
    }
  });

  return response.data; // { access_token, refresh_token, expires_in }
}
```

**Note:** Refresh tokens are single-use. Each refresh returns a new `refresh_token`, so persist it immediately and discard the old one.
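
Because each refresh token works only once, two concurrent requests that both refresh can race, and the second may fail. The sketch below shares one in-flight refresh among callers in a single process. `createTokenGetter`, the `saveTokens` callback, and the 60-second margin are assumptions; `refreshFn` stands in for a function like `refreshTokens`.

```javascript
// Assumption: refresh 60 seconds early to allow for clock skew and latency
const REFRESH_MARGIN_MS = 60 * 1000;

// Hypothetical factory: returns an async function that yields a valid access token
function createTokenGetter(initialTokens, refreshFn, saveTokens, now = Date.now) {
  let tokens = initialTokens;
  let pending = null; // The in-flight refresh promise, if any

  async function refresh() {
    const data = await refreshFn(tokens.refresh_token);
    tokens = {
      access_token: data.access_token,
      refresh_token: data.refresh_token, // Replaces the consumed refresh token
      expires_at: now() + data.expires_in * 1000
    };
    await saveTokens(tokens);
    return tokens;
  }

  return async function getAccessToken() {
    if (now() < tokens.expires_at - REFRESH_MARGIN_MS) {
      return tokens.access_token;
    }

    // Start a refresh only if none is running; other callers await the same promise
    if (!pending) {
      pending = refresh().finally(() => { pending = null; });
    }
    return (await pending).access_token;
  };
}
```

This guard only covers one process. Multi-instance deployments would need a shared lock, for example in Redis.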

## Deep Linking

After web-based OAuth completes, request a deeplink that opens your app in the Zoom client:

```javascript
const response = await axios.post('https://api.zoom.us/v2/zoomapp/deeplink',
  { action: '' },
  { headers: { 'Authorization': `Bearer ${accessToken}` } }
);

const { deeplink } = response.data;
// Redirect user to this URL to open app in Zoom client
```

## Required Scopes

| Scope | Description |
|-------|-------------|
| `zoomapp:inmeeting` | In-meeting functionality (most common) |
| `user:read` | Read user profile |
| `meeting:read` | Read meeting details |
| `meeting:write` | Create/modify meetings |
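
The token response includes a `scope` field, which an app can check before calling an API. A minimal sketch, assuming the field is a space-delimited list as in RFC 6749 and that exact string matching is sufficient; `missingScopes` is a hypothetical name.

```javascript
// Hypothetical helper: lists the required scopes absent from the granted scope string
function missingScopes(grantedScope, requiredScopes) {
  // Assumption: scopes are separated by spaces; filter(Boolean) drops empty entries
  const granted = new Set((grantedScope || '').split(' ').filter(Boolean));
  return requiredScopes.filter((scope) => !granted.has(scope));
}

console.log(missingScopes('zoomapp:inmeeting user:read', ['user:read', 'meeting:write']));
// [ 'meeting:write' ]
```

A non-empty result suggests the app should request authorization again with the missing scopes configured.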

## Token Storage Patterns

| Pattern | When to Use |
|---------|-------------|
| **Redis** | Multi-instance production servers |
| **Session cookie** | Simple single-server apps |
| **Firestore** | Serverless (Firebase) |
| **Encrypted database** | Complex apps with user accounts |
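
For the encrypted database pattern, one option is to encrypt the token object before writing it. The sketch below uses AES-256-GCM as an assumed choice, not a Zoom requirement; `encryptTokens`, `decryptTokens`, and the `iv | tag | ciphertext` layout are hypothetical, and the 32-byte key is assumed to come from a secret manager.

```javascript
const crypto = require('crypto');

const IV_BYTES = 12;  // Standard nonce size for GCM
const TAG_BYTES = 16; // Default GCM authentication tag size

// Hypothetical helper: returns base64(iv | tag | ciphertext); key must be 32 bytes
function encryptTokens(tokens, key) {
  const iv = crypto.randomBytes(IV_BYTES); // Fresh IV for every encryption
  const cipher = crypto.createCipheriv('aes-256-gcm', key, iv);
  const ciphertext = Buffer.concat([
    cipher.update(JSON.stringify(tokens), 'utf8'),
    cipher.final()
  ]);
  return Buffer.concat([iv, cipher.getAuthTag(), ciphertext]).toString('base64');
}

// Hypothetical helper: throws if the key is wrong or the payload was modified
function decryptTokens(payload, key) {
  const raw = Buffer.from(payload, 'base64');
  const iv = raw.subarray(0, IV_BYTES);
  const tag = raw.subarray(IV_BYTES, IV_BYTES + TAG_BYTES);
  const ciphertext = raw.subarray(IV_BYTES + TAG_BYTES);

  const decipher = crypto.createDecipheriv('aes-256-gcm', key, iv);
  decipher.setAuthTag(tag);
  const plaintext = Buffer.concat([decipher.update(ciphertext), decipher.final()]);
  return JSON.parse(plaintext.toString('utf8'));
}
```

GCM authenticates the data as well as encrypting it, so a tampered record fails to decrypt instead of yielding altered tokens.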

## Resources

- **Auth docs**: https://developers.zoom.us/docs/zoom-apps/authentication/
- **In-Client OAuth example**: [../examples/in-client-oauth.md](../examples/in-client-oauth.md)
- **oauth skill**: [../../oauth/SKILL.md](../../oauth/SKILL.md)
