# Zoom Mail Integration

Integrate with Zoom Mail through the REST API, and build mail plugins with the Zoom Apps SDK.

## Overview

**Important**: There is no standalone "ZMail JS SDK". Zoom Mail integration uses:
1. **Zoom Mail REST API** - Server-side email operations
2. **Zoom Apps SDK** - Mail plugins that run inside the Zoom client

## Prerequisites

- Zoom Workplace Pro, Standard Pro, Business, or Enterprise account
- Zoom Mail enabled (Pro accounts have it by default; Business/Enterprise must enable)
- OAuth app with mail scopes

## Zoom Mail REST API

### Base URL

```
https://api.zoom.us/v2/emails
```

### Key Endpoints

| Method | Endpoint | Description |
|--------|----------|-------------|
| POST | `/emails/mailboxes/{email}/messages/send` | Send a message |
| POST | `/emails/mailboxes/{email}/messages` | Create/add message to mailbox |
| POST | `/emails/mailboxes/{email}/drafts` | Create draft |
| POST | `/emails/mailboxes/{email}/labels` | Create label |
| GET | `/emails/mailboxes/me/profile` | Get mailbox profile |
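
Every path in the table shares the `/emails/mailboxes/` prefix, so the URLs can be built in one place. A minimal sketch: `mailboxUrl` is a hypothetical helper.

```javascript
// The table's paths already start with /emails, so the root stops at /v2
const API_ROOT = 'https://api.zoom.us/v2';

// Hypothetical helper: build the full URL for a mailbox resource.
function mailboxUrl(mailbox, resource) {
  return `${API_ROOT}/emails/mailboxes/${mailbox}/${resource}`;
}

console.log(mailboxUrl('me', 'profile'));
// https://api.zoom.us/v2/emails/mailboxes/me/profile
console.log(mailboxUrl('sender@company.zmail.com', 'messages/send'));
// https://api.zoom.us/v2/emails/mailboxes/sender@company.zmail.com/messages/send
```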

### Send Email Example

Emails must be in RFC 2822 format, base64 encoded:

```javascript
// Generate RFC 2822 compliant message
function generateEmailMessage(from, to, subject, body) {
  const message = `From: ${from}\nTo: ${to}\nSubject: ${subject}\n\n${body}`;
  return btoa(message);  // Base64 encode
}

// Send email via API
async function sendEmail(mailbox, toEmail, subject, body) {
  const encodedMessage = generateEmailMessage(mailbox, toEmail, subject, body);
  
  const response = await fetch(
    `https://api.zoom.us/v2/emails/mailboxes/${mailbox}/messages/send`,
    {
      method: 'POST',
      headers: {
        'Authorization': `Bearer ${accessToken}`,
        'Content-Type': 'application/json'
      },
      body: JSON.stringify({
        raw: encodedMessage
      })
    }
  );
  
  return response.json();
}

// Usage
await sendEmail(
  'sender@company.zmail.com',
  'recipient@example.com',
  'Meeting Follow-up',
  'Thank you for attending today\'s meeting.'
);
```
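
Non-ASCII subjects and bodies need MIME encoding, and user-supplied header values can inject extra headers if they contain line breaks. A minimal Node.js sketch covering both: `buildRawMessage` and its helpers are hypothetical, and `raw` is base64 encoded as in the example above.

```javascript
// Hypothetical helper: reject CR/LF so a value cannot inject extra headers
function assertHeaderSafe(name, value) {
  if (/[\r\n]/.test(value)) {
    throw new Error(`${name} must not contain line breaks`);
  }
}

// Hypothetical helper: wrap non-ASCII subjects in one RFC 2047 encoded-word
function encodeSubject(subject) {
  if (/^[\x20-\x7e]*$/.test(subject)) return subject;
  return `=?UTF-8?B?${Buffer.from(subject, 'utf8').toString('base64')}?=`;
}

// Hypothetical helper: build the value for the `raw` field
function buildRawMessage({ from, to, subject, body, date = new Date() }) {
  Object.entries({ from, to, subject }).forEach(([k, v]) => assertHeaderSafe(k, v));

  // MIME base64 body, wrapped at 76 characters per line
  const encodedBody = Buffer.from(body.replace(/\r?\n/g, '\r\n'), 'utf8')
    .toString('base64')
    .replace(/.{76}(?=.)/g, '$&\r\n');

  const message = [
    `From: ${from}`,
    `To: ${to}`,
    `Subject: ${encodeSubject(subject)}`,
    `Date: ${date.toUTCString().replace('GMT', '+0000')}`,
    'MIME-Version: 1.0',
    'Content-Type: text/plain; charset=UTF-8',
    'Content-Transfer-Encoding: base64',
    '',
    encodedBody
  ].join('\r\n');

  // Base64 encode the whole message
  return Buffer.from(message, 'utf8').toString('base64');
}

const raw = buildRawMessage({
  from: 'sender@company.zmail.com',
  to: 'recipient@example.com',
  subject: 'Café follow-up',
  body: 'Merci, à bientôt.'
});
console.log(Buffer.from(raw, 'base64').toString('utf8'));
```

RFC 2047 caps an encoded-word at 75 characters, so long non-ASCII subjects would need to be split into several encoded-words, which this sketch does not do.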

### Create Draft

```javascript
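// Reuses generateEmailMessage() from the send example
async function createDraft(mailbox, to, subject, body) {
  const encodedMessage = generateEmailMessage(mailbox, to, subject, body);

  const response = await fetch(
    `https://api.zoom.us/v2/emails/mailboxes/${mailbox}/drafts`,
    {
      method: 'POST',
      headers: {
        'Authorization': `Bearer ${accessToken}`,
        'Content-Type': 'application/json'
      },
      body: JSON.stringify({
        raw: encodedMessage
      })
    }
  );

  // Surface HTTP errors instead of failing silently
  if (!response.ok) {
    throw new Error(`Create draft failed: ${response.status} ${await response.text()}`);
  }
}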
```

### Get Mailbox Profile

```javascript
const profile = await fetch(
  'https://api.zoom.us/v2/emails/mailboxes/me/profile',
  {
    headers: { 'Authorization': `Bearer ${accessToken}` }
  }
).then(r => r.json());

console.log('Email:', profile.email);
```
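
The send, draft, and profile calls repeat the same headers, so they can share one request function. A minimal sketch for Node.js 18+: `zoomMailRequest`, its options, and `stubFetch` are hypothetical, and it assumes successful responses are either JSON or empty.

```javascript
// Hypothetical helper: one place for auth headers, status checks, and parsing.
// fetchImpl is injectable so the helper can be exercised without a network.
async function zoomMailRequest(path, { accessToken, method = 'GET', body, fetchImpl = fetch }) {
  const headers = { 'Authorization': `Bearer ${accessToken}` };
  if (body !== undefined) headers['Content-Type'] = 'application/json';

  const response = await fetchImpl(`https://api.zoom.us/v2${path}`, {
    method,
    headers,
    body: body === undefined ? undefined : JSON.stringify(body)
  });

  const text = await response.text();
  if (!response.ok) {
    const error = new Error(`${method} ${path} failed: ${response.status} ${text}`);
    error.status = response.status;  // Lets callers branch on e.g. 401
    throw error;
  }

  // Assumption: success bodies are JSON or empty
  return text ? JSON.parse(text) : null;
}

// Hypothetical stub standing in for the real API
const stubFetch = async () => ({
  ok: true,
  status: 200,
  text: async () => JSON.stringify({ email: 'sender@company.zmail.com' })
});

zoomMailRequest('/emails/mailboxes/me/profile', { accessToken: 'token', fetchImpl: stubFetch })
  .then(profile => console.log('Email:', profile.email));
// Email: sender@company.zmail.com
```

Reading the body as text first avoids a JSON parse error on empty responses and keeps the server's message available when a call fails.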

## Zoom Apps SDK - Mail Plugins

Use the Zoom Apps SDK to build apps that run inside the Zoom Mail tab.

### Installation

```bash
npm install @zoom/appssdk
```

Or via CDN:
```html
<script src="https://appssdk.zoom.us/sdk.js"></script>
```

### Initialize for Mail Context

```javascript
// IMPORTANT: Do NOT declare "let zoomSdk" - causes redeclaration error
// The SDK defines window.zoomSdk globally
let sdk = window.zoomSdk;

async function init() {
  try {
    const configResponse = await sdk.config({
      popout: true,
      capabilities: ['insertContentToMailActiveEditor'],
      version: '0.16'
    });
    
    console.log('Running in context:', configResponse.runningContext);
    // Will be "mailTab" when running in Zoom Mail
  } catch (error) {
    console.error('Not running inside Zoom client:', error);
  }
}
```
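
Mail features only work in the Mail tab, so a plugin can check `runningContext` before enabling its UI. A minimal sketch: `initMailPlugin`, its return shape, and `mockSdk` are hypothetical, and the `"mailTab"` value is taken from this page, so confirm it against what your client reports.

```javascript
// Assumption: context name as documented on this page
const MAIL_CONTEXT = 'mailTab';

// Hypothetical helper: report whether mail features can be enabled, and why not
async function initMailPlugin(sdk) {
  if (!sdk) return { ready: false, reason: 'SDK not loaded' };

  try {
    const { runningContext } = await sdk.config({
      capabilities: ['insertContentToMailActiveEditor'],
      version: '0.16'
    });
    if (runningContext !== MAIL_CONTEXT) {
      return { ready: false, reason: `Unsupported context: ${runningContext}` };
    }
    return { ready: true };
  } catch (error) {
    return { ready: false, reason: `Config failed: ${error.message}` };
  }
}

// Hypothetical mock so the sketch runs outside the Zoom client
const mockSdk = { config: async () => ({ runningContext: 'mailTab' }) };

initMailPlugin(mockSdk).then(result => console.log(result.ready));
// true
```

Inside the Zoom client, pass `window.zoomSdk` in place of the mock and show `reason` to the user when `ready` is false.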

### Insert Content into the Mail Editor

Insert HTML content into the active mail composer:

```javascript
// Insert content into mail editor (must comply with Tiptap HTML specs)
await sdk.insertContentToMailActiveEditor({
  html: '<p>This content will be inserted into the email body.</p>'
});
```
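
When the content comes from plain text (user input, a CRM field, a translation), it should be escaped before it is passed as `html`. A minimal sketch: `escapeHtml` and `textToHtml` are hypothetical helpers.

```javascript
// Hypothetical helper: neutralize characters that have meaning in HTML
function escapeHtml(text) {
  return text
    .replace(/&/g, '&amp;')  // Must run first so later entities are not re-escaped
    .replace(/</g, '&lt;')
    .replace(/>/g, '&gt;')
    .replace(/"/g, '&quot;')
    .replace(/'/g, '&#39;');
}

// Hypothetical helper: each non-empty line becomes a paragraph.
function textToHtml(text) {
  return text
    .replace(/\r\n/g, '\n')
    .split(/\n+/)
    .map(paragraph => paragraph.trim())
    .filter(paragraph => paragraph.length > 0)
    .map(paragraph => `<p>${escapeHtml(paragraph)}</p>`)
    .join('');
}

console.log(textToHtml('Hi Sam,\n\nCost is <5% & falling.'));
// <p>Hi Sam,</p><p>Cost is &lt;5% &amp; falling.</p>
```

The result can then be passed as `sdk.insertContentToMailActiveEditor({ html: textToHtml(text) })`.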

### Mail Plugin Use Cases

| Use Case | Description |
|----------|-------------|
| **Email Templates** | Insert pre-built email templates |
| **Signature Manager** | Dynamic email signatures |
| **Meeting Links** | Auto-insert Zoom meeting links |
| **CRM Integration** | Pull contact info into emails |
| **Translation** | Translate email content |
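
The template and meeting link use cases can be combined by filling placeholders and inserting the result. A minimal sketch: the `{{key}}` syntax, `renderTemplate`, `insertMeetingLink`, the mock SDK, and the sample URL are all hypothetical.

```javascript
// Hypothetical template.
const INVITE_TEMPLATE =
  '<p>Hi {{name}},</p><p>Join here: {{joinUrl}}</p>';

const HTML_ENTITIES = { '&': '&amp;', '<': '&lt;', '>': '&gt;', '"': '&quot;', "'": '&#39;' };

// Hypothetical helper: replace each {{key}} with its HTML-escaped value
function renderTemplate(template, values) {
  return template.replace(/\{\{(\w+)\}\}/g, (match, key) => {
    if (!Object.prototype.hasOwnProperty.call(values, key)) {
      throw new Error(`Missing template value: ${key}`);
    }
    return String(values[key]).replace(/[&<>"']/g, ch => HTML_ENTITIES[ch]);
  });
}

// Hypothetical helper: validate the link, then insert the rendered HTML
async function insertMeetingLink(sdk, name, joinUrl) {
  // Escaping alone does not block schemes such as javascript:
  if (new URL(joinUrl).protocol !== 'https:') {
    throw new Error('joinUrl must use https');
  }
  const html = renderTemplate(INVITE_TEMPLATE, { name, joinUrl });
  await sdk.insertContentToMailActiveEditor({ html });
  return html;
}

// Hypothetical mock that prints instead of inserting
const mockSdk = { insertContentToMailActiveEditor: async ({ html }) => console.log(html) };

insertMeetingLink(mockSdk, 'Sam', 'https://example.com/join');
// <p>Hi Sam,</p><p>Join here: https://example.com/join</p>
```

Throwing on a missing value keeps an unfilled placeholder from reaching the recipient.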

## Authentication

### Server-to-Server OAuth (for REST API)

```javascript
async function getAccessToken() {
  const response = await fetch('https://zoom.us/oauth/token', {
    method: 'POST',
    headers: {
      'Authorization': 'Basic ' + btoa(`${clientId}:${clientSecret}`),
      'Content-Type': 'application/x-www-form-urlencoded'
    },
    body: 'grant_type=client_credentials'
  });
  
  const data = await response.json();
  return data.access_token;  // Valid for 1 hour
}
```
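
Because a token is valid for 1 hour, it can be cached and refreshed shortly before it expires instead of being requested for every call. A minimal in-memory sketch: `createTokenCache`, its options, and the 60-second margin are hypothetical choices.

```javascript
// Hypothetical helper: cache a token and refresh it shortly before expiry
function createTokenCache(fetchToken, {
  ttlMs = 60 * 60 * 1000,  // 1 hour token lifetime
  marginMs = 60 * 1000,    // Assumption: refresh 60 seconds early
  now = Date.now           // Injectable clock for testing
} = {}) {
  let token = null;
  let expiresAt = 0;
  let pending = null;

  return async function getToken() {
    if (token && now() < expiresAt - marginMs) return token;

    // Concurrent callers share a single in-flight refresh
    if (!pending) {
      const requestedAt = now();
      pending = Promise.resolve()
        .then(fetchToken)
        .then(newToken => {
          token = newToken;
          expiresAt = requestedAt + ttlMs;
          return newToken;
        })
        .finally(() => { pending = null; });  // Allows a retry after a failure
    }
    return pending;
  };
}

// Hypothetical token source that counts how often it is called
let calls = 0;
const getToken = createTokenCache(async () => `token-${++calls}`);

Promise.all([getToken(), getToken()]).then(tokens => console.log(tokens.join(' ')));
// token-1 token-1
```

In real use, wrap the function above with `createTokenCache(getAccessToken)`. The cache is per process, so multiple server instances would each hold their own token.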

## Required Scopes

| Scope | Description |
|-------|-------------|
| `mail:read` | Read mailbox data |
| `mail:write` | Send emails, create drafts |
| `mail:read:admin` | Admin read access |
| `mail:write:admin` | Admin write access |
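
Checking granted scopes up front gives a clearer failure than a rejected API call. A minimal sketch: `OPERATION_SCOPES` and `canPerform` are hypothetical, and it assumes both that the token response carries a space-separated `scope` string (the OAuth 2.0 convention) and that an admin scope covers the same operations as its non-admin counterpart.

```javascript
// Hypothetical mapping: any one listed scope is enough for the operation.
// Assumption: admin scopes cover the matching non-admin operations.
const OPERATION_SCOPES = {
  readProfile: ['mail:read', 'mail:read:admin'],
  sendMessage: ['mail:write', 'mail:write:admin'],
  createDraft: ['mail:write', 'mail:write:admin']
};

// Hypothetical helper. Assumption: grantedScope is a space-separated string.
function canPerform(operation, grantedScope) {
  const accepted = OPERATION_SCOPES[operation];
  if (!accepted) throw new Error(`Unknown operation: ${operation}`);

  // Compare whole scope names so "mail:read" never matches by substring
  const granted = new Set(grantedScope.split(' ').filter(Boolean));
  return accepted.some(scope => granted.has(scope));
}

console.log(canPerform('readProfile', 'mail:read'));  // true
console.log(canPerform('sendMessage', 'mail:read'));  // false
```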

## Limitations

| Limitation | Notes |
|------------|-------|
| Account requirement | Zoom Workplace Pro or higher, with Zoom Mail enabled |
| Email format | Must be RFC 2822 compliant and base64 encoded |
| Plugin context | Zoom Apps SDK mail features work only in the Mail tab |
| HTML in editor | Must comply with Tiptap specifications |
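
The email format limitation can be partly checked locally before calling the API. A minimal Node.js sketch: `checkRawMessage` is a hypothetical helper that tests only three RFC 2822 rules (CRLF line endings, required `From` and `Date` headers, 998-character line limit), so it is not a full validator.

```javascript
// Hypothetical helper: list basic RFC 2822 problems in a base64 `raw` value
function checkRawMessage(raw) {
  const message = Buffer.from(raw, 'base64').toString('utf8');
  const problems = [];

  // CR and LF must only appear together as CRLF
  if (/\r(?!\n)|(?<!\r)\n/.test(message)) {
    problems.push('bare CR or LF line ending');
  }

  // Headers end at the first blank line
  const headerBlock = message.split(/\r?\n\r?\n/)[0];
  for (const name of ['From', 'Date']) {
    if (!new RegExp(`^${name}:`, 'mi').test(headerBlock)) {
      problems.push(`missing ${name} header`);
    }
  }

  // The limit excludes the CRLF; measured here in bytes
  if (message.split(/\r?\n/).some(line => Buffer.byteLength(line, 'utf8') > 998)) {
    problems.push('line longer than 998 characters');
  }

  return problems;
}

const sample = Buffer.from('From: a@example.com\nSubject: Hi\n\nBody').toString('base64');
console.log(checkRawMessage(sample).join(', '));
// bare CR or LF line ending, missing Date header
```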

## Resources

- **Zoom Mail API Docs**: https://developers.zoom.us/docs/api/rest/zoom-mail/
- **Zoom Mail Overview**: https://developers.zoom.us/docs/mail/
- **Zoom Apps SDK**: https://github.com/zoom/appssdk
- **NPM Package**: https://www.npmjs.com/package/@zoom/appssdk
- **Sample Implementation**: https://github.com/Wrightlab1/ZoomMailAPI
