# Common Issues

Quick diagnostics for Zoom Apps SDK problems.

## Diagnostic Table

| Issue | Cause | Solution |
|-------|-------|----------|
| App shows blank panel | Domain not in allowlist | Marketplace > Feature > Add Allow List > add your domain |
| `zoomSdk is not defined` | SDK script not loaded | Add `<script src="https://appssdk.zoom.us/sdk.js"></script>` |
| `SyntaxError: redeclaration of non-configurable global property` | Declared `let zoomSdk` | Use `let sdk = window.zoomSdk` instead |
| `config()` throws an error | Not running in the Zoom client | Wrap the call in try/catch and show a browser fallback UI |
| `config()` hangs forever | SDK not initialized | Race the call against a 3-second timeout, then show the fallback UI |
| API call fails silently | Missing OAuth scope | Add required scopes in Marketplace > Scopes tab |
| `authorize()` doesn't work | Wrong OAuth flow | Use In-Client OAuth: call `authorize()` and handle the result in `onAuthorized` |
| `postMessage` not received | Instances not connected | Call `connect()` first, wait for `onConnect` |
| `runRenderingContext` fails | Missing capability | Add `'runRenderingContext'` to the `config()` capabilities |
| App works then stops | Tunnel URL changed (ngrok/cloudflared/etc.) | Update every Marketplace URL that points at your tunnel domain (home page, redirect URLs, etc.) |
| CORS errors | Backend URL mismatch | Fetch from the same origin as the frontend, or configure CORS on the backend |
| Cookies not persisting | Wrong cookie settings | Set `sameSite: 'none', secure: true` on the cookie |
| OAuth token exchange returns 400 | Wrong redirect URI | Ensure the redirect URI in code matches the one in Marketplace exactly |
| 403 from Zoom REST API | Token expired | Implement token refresh with `refresh_token` |
| App loads in browser but not in Zoom | CSP headers wrong | Add `frame-ancestors 'self' zoom.us *.zoom.us` to the `Content-Security-Policy` header |
| `unsupportedApis` contains your API | Old Zoom client | User needs to update Zoom client |
| Collaborate/Layers APIs missing | Host privileges or client/version mismatch | Check `unsupportedApis` + `clientVersion`; ensure required features enabled in Marketplace; test as meeting host where required |
| `drawImage` fails in camera mode | CEF (Chromium Embedded Framework) not ready | Add retry with exponential backoff (see camera-mode example) |
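
The missing-script, throwing, and hanging `config()` cases can share one guard. This is a minimal sketch: `initZoomSdk` is a hypothetical helper name.

```javascript
// Hypothetical helper: resolves with the config() response,
// or null when the app should show its browser fallback UI.
async function initZoomSdk(sdk, capabilities, timeoutMs = 3000) {
  if (!sdk) return null; // sdk.js did not load

  let timer;
  const timeout = new Promise((_, reject) => {
    timer = setTimeout(() => reject(new Error('config() timed out')), timeoutMs);
  });

  try {
    return await Promise.race([sdk.config({ capabilities, version: '0.16' }), timeout]);
  } catch (err) {
    console.warn('Zoom SDK unavailable:', err?.message ?? err);
    return null;
  } finally {
    clearTimeout(timer); // Drop the pending timer on every exit path
  }
}
```

Call it as `initZoomSdk(window.zoomSdk, ['runRenderingContext'])`. Taking the SDK as a parameter named `sdk` also avoids redeclaring the `zoomSdk` global.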
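
For In-Client OAuth, the result arrives through `onAuthorized` rather than a redirect. A rough sketch: `authorize()` accepts `codeChallenge` and `state`, and the event carries `code` and `state`; `authorizeInClient` is a hypothetical name.

```javascript
// Hypothetical helper: resolves with the authorization code.
function authorizeInClient(sdk, { codeChallenge, state }) {
  return new Promise((resolve, reject) => {
    // Register the listener before authorize() so the event is not missed.
    sdk.addEventListener('onAuthorized', (event) => {
      if (event.state !== state) {
        reject(new Error('OAuth state mismatch'));
        return;
      }
      resolve(event.code);
    });

    sdk.authorize({ codeChallenge, state }).catch(reject);
  });
}
```

Send the resolved code to your backend for the token exchange, so the client secret never reaches the frontend.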
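
Lost `postMessage` calls usually come down to ordering. This sketch shows the `connect()`, `onConnect`, `postMessage` sequence; `connectThenSend` is a hypothetical name, and it is meant for instances that are not yet connected.

```javascript
// Hypothetical helper: sends a message only after onConnect has fired.
async function connectThenSend(sdk, message) {
  // Listen first so a fast connection event is not missed.
  const connected = new Promise((resolve) => sdk.addEventListener('onConnect', resolve));

  await sdk.connect();
  await connected;

  return sdk.postMessage(message);
}
```

Use this for the first message only. Once connected, call `postMessage` directly.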
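
Token refresh belongs on the backend. A minimal Node.js 18+ sketch, using the token endpoint `https://zoom.us/oauth/token` with HTTP Basic client authentication and refreshing when an expired token surfaces as HTTP 403. The function names and the `session` and `creds` shapes are hypothetical.

```javascript
// Hypothetical shapes:
//   session = { accessToken, refreshToken }
//   creds   = { clientId, clientSecret }
async function refreshTokens(session, creds, fetchFn = fetch) {
  const basic = Buffer.from(`${creds.clientId}:${creds.clientSecret}`).toString('base64');
  const res = await fetchFn('https://zoom.us/oauth/token', {
    method: 'POST',
    headers: { Authorization: `Basic ${basic}` },
    body: new URLSearchParams({
      grant_type: 'refresh_token',
      refresh_token: session.refreshToken,
    }),
  });
  if (!res.ok) throw new Error(`Token refresh failed: ${res.status}`);

  const data = await res.json();
  session.accessToken = data.access_token;
  // Keep the new refresh token if one is returned.
  session.refreshToken = data.refresh_token ?? session.refreshToken;
}

// GET a REST URL, refreshing and retrying once on 403.
async function zoomApiGet(url, session, creds, fetchFn = fetch) {
  const call = () =>
    fetchFn(url, { headers: { Authorization: `Bearer ${session.accessToken}` } });

  let res = await call();
  if (res.status === 403) { // Token expired
    await refreshTokens(session, creds, fetchFn);
    res = await call();
  }
  return res;
}
```

Retrying only once prevents a revoked grant from causing an endless refresh loop. Persist `session` after each refresh.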
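
The `drawImage` retry can be a generic exponential backoff wrapper. This is a sketch, not the camera-mode example itself: `retryWithBackoff`, the 5 attempts, and the 100 ms base delay are assumptions to tune for your app.

```javascript
// Hypothetical helper: retries fn, doubling the delay after each failure.
// Assumed defaults wait 100, 200, 400, then 800 ms between 5 attempts.
async function retryWithBackoff(fn, { attempts = 5, baseDelayMs = 100 } = {}) {
  for (let attempt = 0; ; attempt++) {
    try {
      return await fn();
    } catch (err) {
      if (attempt + 1 >= attempts) throw err; // Out of attempts
      const delay = baseDelayMs * 2 ** attempt;
      await new Promise((resolve) => setTimeout(resolve, delay));
    }
  }
}
```

Wrap the call as `retryWithBackoff(() => sdk.drawImage(options))`, where `options` is your existing `drawImage` argument.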

## Error Codes

Common SDK error codes from `config()` and API calls:

| Code | Meaning | Fix |
|------|---------|-----|
| `INVALID_PARAMETERS` | Wrong argument format | Check API docs for correct parameter shape |
| `NOT_SUPPORTED` | API not available in this context | Check running context and `unsupportedApis` |
| `PERMISSION_DENIED` | Missing capability or scope | Add to `config()` capabilities AND Marketplace scopes |
| `INTERNAL_ERROR` | SDK internal failure | Retry, check Zoom client version |
| `NOT_CONFIGURED` | `config()` not called yet | Call `config()` before any other SDK method |

## Quick Diagnostic Workflow

```
App doesn't work?
    │
    ├─ Blank panel, no errors?
    │       └─ Domain allowlist. Check Marketplace > Feature > Add Allow List
    │
    ├─ JavaScript error in console?
    │       ├─ "redeclaration" → Use `let sdk = window.zoomSdk`
    │       ├─ "not defined" → SDK script not loaded
    │       └─ "not configured" → Call config() first
    │
    ├─ config() fails?
    │       ├─ In browser → Expected. Not running in Zoom.
    │       └─ In Zoom → Check capabilities match scopes
    │
    ├─ API call returns error?
    │       ├─ PERMISSION_DENIED → Add scope in Marketplace
    │       ├─ NOT_SUPPORTED → Wrong running context
    │       └─ INVALID_PARAMETERS → Check argument format
    │
    └─ Works locally, fails after deploy?
            ├─ Domain allowlist updated?
            ├─ HTTPS configured?
            └─ Cookies: SameSite=None, Secure=true?
```
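
The cookie check in the last branch, together with the CSP fix from the diagnostic table, comes down to two response headers. A minimal sketch for a Node.js `http` response; `setZoomHeaders` and the `sid` cookie name are hypothetical, and `HttpOnly` is an added assumption for a server-side session cookie.

```javascript
// Hypothetical helper: res is a Node.js http.ServerResponse.
function setZoomHeaders(res, sessionId) {
  // Sets only frame-ancestors; setHeader replaces any existing CSP value.
  res.setHeader(
    'Content-Security-Policy',
    "frame-ancestors 'self' zoom.us *.zoom.us"
  );

  // Assumption: cookie named `sid`, not read by frontend code (HttpOnly).
  // Browsers reject SameSite=None cookies that lack Secure.
  res.setHeader(
    'Set-Cookie',
    `sid=${encodeURIComponent(sessionId)}; Path=/; HttpOnly; Secure; SameSite=None`
  );
}
```

If your app already sends a CSP, append the `frame-ancestors` directive to it instead of overwriting the header.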

## Enable SDK Debug Logging

```javascript
// Check supported APIs at runtime
const { supportedApis } = await zoomSdk.getSupportedJsApis();
console.log('Supported APIs:', supportedApis);

// Check what was unsupported after config
const config = await zoomSdk.config({...});
console.log('Unsupported:', config.unsupportedApis);
console.log('Client version:', config.clientVersion);
console.log('Running context:', config.runningContext);
```
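
The same `config()` response can gate features instead of only being logged. A small sketch, assuming `unsupportedApis` is an array of API name strings; `findMissingApis` is a hypothetical name.

```javascript
// Hypothetical helper: lists the required APIs this client cannot run.
// Assumption: unsupportedApis is an array of API name strings.
function findMissingApis(required, config) {
  const unsupported = new Set(config.unsupportedApis ?? []);
  return required.filter((api) => unsupported.has(api));
}
```

If `findMissingApis(['runRenderingContext', 'drawImage'], config)` returns a non-empty list, hide the feature and prompt the user to update their Zoom client.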

## Resources

- **Debugging guide**: [debugging.md](debugging.md)
- **Migration guide**: [migration.md](migration.md)
