# Debugging Guide

Local development setup, ngrok configuration, browser preview, DevTools access, and request inspection.

## ngrok Setup

Zoom Apps must be served over HTTPS. ngrok meets this requirement during development by exposing your local server through a public HTTPS tunnel.

```bash
# Install ngrok (https://ngrok.com)
# Then start tunnel:
ngrok http 3000
```

Copy the `https://xxxxx.ngrok.io` URL.
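
Copying the URL by hand can also be scripted. This is a minimal sketch, assuming Node 18+ (for global `fetch`), that the ngrok agent serves its local API at `http://127.0.0.1:4040/api/tunnels`, and that each tunnel entry has a `public_url` field. The helper names are hypothetical.

```javascript
// Assumption: default local address of the ngrok agent API
const NGROK_TUNNELS_API = 'http://127.0.0.1:4040/api/tunnels';

// Hypothetical helper: return the first HTTPS tunnel URL in the API payload
function pickHttpsUrl(payload) {
  const tunnel = (payload.tunnels || []).find((t) => t.public_url.startsWith('https://'));
  if (!tunnel) throw new Error('No HTTPS tunnel found');
  return tunnel.public_url;
}

// Hypothetical helper: query the running ngrok agent (not called in this sample)
async function getTunnelUrl() {
  const res = await fetch(NGROK_TUNNELS_API);
  if (!res.ok) throw new Error(`ngrok API returned ${res.status}`);
  return pickHttpsUrl(await res.json());
}

// Hand-written sample payload in the assumed response shape
const samplePayload = {
  tunnels: [{ public_url: 'http://xxxxx.ngrok.io' }, { public_url: 'https://xxxxx.ngrok.io' }]
};
console.log(pickHttpsUrl(samplePayload)); // prints "https://xxxxx.ngrok.io"
```

With ngrok running, `getTunnelUrl().then(console.log)` should print the current tunnel URL.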

### ngrok Free Tier Limitation

Free ngrok URLs **change on every restart**. Each time, you must update four values in Marketplace:

1. **Home URL**: `https://xxxxx.ngrok.io`
2. **Redirect URL**: `https://xxxxx.ngrok.io/auth`
3. **OAuth Allow List**: `https://xxxxx.ngrok.io`
4. **Domain Allow List**: `xxxxx.ngrok.io` (no protocol)
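
All four values derive from the same tunnel URL. A minimal sketch that computes them, assuming your OAuth callback route is `/auth` as listed above (the function and key names are hypothetical):

```javascript
// Hypothetical helper: derive the four Marketplace values from one tunnel URL
function marketplaceValues(tunnelUrl) {
  // origin keeps the protocol and drops any path; hostname drops the protocol too
  const { origin, hostname } = new URL(tunnelUrl);
  return {
    homeUrl: origin,
    redirectUrl: `${origin}/auth`, // assumes the callback route is /auth
    oauthAllowList: origin,
    domainAllowList: hostname
  };
}

console.table(marketplaceValues('https://xxxxx.ngrok.io/'));
```

Parsing with `URL` avoids a stray trailing slash in the URLs and a leftover `https://` in the Domain Allow List entry.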

**Tip:** A paid ngrok plan ($8/mo) gives you a stable subdomain (e.g., `https://myapp.ngrok.io`), so these values only need to be set once.

## Marketplace Configuration for Local Dev

In [Zoom Marketplace](https://marketplace.zoom.us/) -> Your App:

### Feature tab -> Zoom App
- **Home URL**: `https://xxxxx.ngrok.io`
- **Share URL** (optional): `https://xxxxx.ngrok.io`

### Feature tab -> OAuth Redirect URL
- **Redirect URL for OAuth**: `https://xxxxx.ngrok.io/auth`
- **Add Allow List**: `https://xxxxx.ngrok.io`

### Feature tab -> Domain Allow List
- `xxxxx.ngrok.io`
- `appssdk.zoom.us` (if using CDN)

### Scopes tab
- `zoomapp:inmeeting` (minimum required)
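
These settings have to agree with each other. The sketch below checks a hand-maintained local copy of them against the rules listed above. It does not call any Marketplace API, the object shape and function name are hypothetical, and its exact-match comparisons may differ from how Marketplace itself matches entries.

```javascript
// Hypothetical helper: report mismatches in a local copy of the Marketplace settings
function checkMarketplaceConfig(cfg) {
  const problems = [];
  const home = new URL(cfg.homeUrl);
  const redirect = new URL(cfg.redirectUrl);

  if (home.protocol !== 'https:') problems.push('Home URL must use HTTPS');
  if (!cfg.oauthAllowList.includes(redirect.origin)) {
    problems.push('Redirect origin missing from OAuth allow list');
  }
  if (cfg.domainAllowList.some((d) => d.includes('://'))) {
    problems.push('Domain allow list entries must not include a protocol');
  }
  if (!cfg.domainAllowList.includes(home.hostname)) {
    problems.push('Home URL host missing from domain allow list');
  }
  if (cfg.usesCdn && !cfg.domainAllowList.includes('appssdk.zoom.us')) {
    problems.push('appssdk.zoom.us missing from domain allow list');
  }
  if (!cfg.scopes.includes('zoomapp:inmeeting')) {
    problems.push('zoomapp:inmeeting scope missing');
  }
  return problems;
}

// Hypothetical object shape, filled with the values from this guide
const localConfig = {
  homeUrl: 'https://xxxxx.ngrok.io',
  redirectUrl: 'https://xxxxx.ngrok.io/auth',
  oauthAllowList: ['https://xxxxx.ngrok.io'],
  domainAllowList: ['xxxxx.ngrok.io', 'appssdk.zoom.us'],
  usesCdn: true,
  scopes: ['zoomapp:inmeeting']
};
console.log(checkMarketplaceConfig(localConfig)); // prints []
```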

## Browser Preview Mode

Test your UI in a regular browser by falling back to mock data when `zoomSdk.config()` fails:

```javascript
import zoomSdk from '@zoom/appssdk';

let isInZoom = false;

async function init() {
  try {
    const config = await zoomSdk.config({
      capabilities: ['getMeetingContext', 'getUserContext'],
      version: '0.16'
    });
    isInZoom = true;
    initZoomApp(config);
  } catch (error) {
    isInZoom = false;
    initBrowserPreview();
  }
}

function initBrowserPreview() {
  // Show mock UI with sample data for development
  const mockMeeting = { meetingID: '123456789', meetingTopic: 'Test Meeting' };
  const mockUser = { screenName: 'Dev User', role: 'host' };
  renderApp(mockMeeting, mockUser);
  console.log('Running in browser preview mode');
}
```
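
A `try`/`catch` fallback only triggers if `config()` rejects. As a precaution against a call that never settles, you could race it against a timer. This is a minimal sketch: the helper names and the 3-second default are assumptions, and the SDK is passed in as an argument so it can be replaced with a fake.

```javascript
// Hypothetical helper: reject if the promise has not settled within `ms` milliseconds
function withTimeout(promise, ms) {
  let timer;
  const timeout = new Promise((_, reject) => {
    timer = setTimeout(() => reject(new Error(`Timed out after ${ms} ms`)), ms);
  });
  return Promise.race([promise, timeout]).finally(() => clearTimeout(timer));
}

// Hypothetical helper: resolves to 'zoom' or 'browser' (3000 ms default is an assumption)
async function detectMode(sdk, timeoutMs = 3000) {
  try {
    const options = { capabilities: ['getMeetingContext', 'getUserContext'], version: '0.16' };
    await withTimeout(sdk.config(options), timeoutMs);
    return 'zoom';
  } catch (error) {
    console.warn('Falling back to browser preview:', error.message);
    return 'browser';
  }
}

// Fake SDK whose config() never settles
const hangingSdk = { config: () => new Promise(() => {}) };
detectMode(hangingSdk, 50).then((mode) => console.log(mode)); // logs the warning, then "browser"
```

In the app, call `detectMode(zoomSdk)`. Keep the timeout generous so a slow but successful `config()` inside Zoom is not treated as browser mode.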

## Opening DevTools in Zoom

The Zoom client's embedded browser supports DevTools:

### Windows
1. Open the Zoom client
2. Open your Zoom App
3. Right-click inside the app panel
4. Select "Inspect Element" (if available)

### Alternative: Remote Debugging
1. Start Zoom with remote debugging enabled
2. Open `chrome://inspect` in Chrome
3. Find your app's WebView in the list of targets and click "inspect"

**Note:** DevTools availability depends on the Zoom client version and settings. Not all surfaces support it.
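
Where DevTools is unavailable, one workaround is to send uncaught errors back through the tunnel so they appear in the ngrok request log. A minimal development-only sketch, assuming the app is served from the ngrok origin; the `/debug-log` route and function names are hypothetical.

```javascript
// Hypothetical helper: `send` has the same (url, options) shape as fetch
function createErrorReporter(send) {
  return function report(error) {
    const err = error instanceof Error ? error : new Error(String(error));
    return send('/debug-log', { // hypothetical route on your dev server
      method: 'POST',
      headers: { 'Content-Type': 'application/json' },
      body: JSON.stringify({ message: err.message, stack: err.stack })
    });
  };
}

// Register listeners only when running in a browser or WebView
if (typeof window !== 'undefined') {
  // Ignore network failures so the reporter cannot trigger itself in a loop
  const report = createErrorReporter((url, options) => fetch(url, options).catch(() => {}));
  window.addEventListener('error', (event) => report(event.error || event.message));
  window.addEventListener('unhandledrejection', (event) => report(event.reason));
}
```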

## Environment Variables

Store credentials in a `.env` file and load them with `dotenv`:

```bash
# .env (never commit this file)
ZOOM_APP_CLIENT_ID=abc123
ZOOM_APP_CLIENT_SECRET=xyz789
ZOOM_APP_REDIRECT_URI=https://xxxxx.ngrok.io/auth
SESSION_SECRET=random-secret-string-here
ZOOM_HOST=https://zoom.us
```

```javascript
// server.js
require('dotenv').config();
// process.env.ZOOM_APP_CLIENT_ID is now available
```
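
A variable missing from `.env` is simply `undefined` at runtime, so the error tends to surface later, for example during OAuth. A minimal sketch of a startup check for the client ID, client secret, redirect URI and session secret (the function name is hypothetical):

```javascript
// Variables to check at startup
const REQUIRED_VARS = [
  'ZOOM_APP_CLIENT_ID',
  'ZOOM_APP_CLIENT_SECRET',
  'ZOOM_APP_REDIRECT_URI',
  'SESSION_SECRET'
];

// Hypothetical helper: names of variables that are unset, empty, or whitespace only
function findMissingVars(env) {
  return REQUIRED_VARS.filter((name) => !env[name] || env[name].trim() === '');
}

// Sample object standing in for process.env
const sampleEnv = {
  ZOOM_APP_CLIENT_ID: 'abc123',
  ZOOM_APP_CLIENT_SECRET: 'xyz789',
  ZOOM_APP_REDIRECT_URI: 'https://xxxxx.ngrok.io/auth',
  SESSION_SECRET: ''
};
console.log(findMissingVars(sampleEnv).join(', ')); // prints "SESSION_SECRET"
```

In `server.js`, call `findMissingVars(process.env)` right after `require('dotenv').config()` and exit if the result is not empty. Log only the names, never the values.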

Add `.env` to `.gitignore`:

```gitignore
.env
.env.local
```

## Common Dev Workflow

```bash
# Terminal 1: Start server
npm run dev

# Terminal 2: Start ngrok
ngrok http 3000

# Then:
# 1. Copy the ngrok URL
# 2. If it changed, update the Marketplace URLs and ZOOM_APP_REDIRECT_URI in .env,
#    then restart the server
# 3. Open the Zoom client
# 4. Click your app in the sidebar or open it during a meeting
# 5. Check the ngrok local request inspector for request logs
```
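
To tell whether the URL changed, compare the origin of `ZOOM_APP_REDIRECT_URI` with the current tunnel URL. A minimal sketch; the function name and both sample hosts are hypothetical, and it assumes `.env` and Marketplace were last updated together.

```javascript
// Hypothetical helper: true when the configured redirect points at a different origin
function isRedirectStale(redirectUri, tunnelUrl) {
  return new URL(redirectUri).origin !== new URL(tunnelUrl).origin;
}

// Hypothetical sample values: the URI saved in .env and the URL after an ngrok restart
const savedRedirect = 'https://old-id.ngrok.io/auth';
const currentTunnel = 'https://new-id.ngrok.io';

if (isRedirectStale(savedRedirect, currentTunnel)) {
  console.log(`Update .env and Marketplace to ${new URL('/auth', currentTunnel).href}`);
  // prints "Update .env and Marketplace to https://new-id.ngrok.io/auth"
}
```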

## ngrok Request Inspector

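ngrok provides a local web UI (by default at `http://127.0.0.1:4040`) that lets you:
- View all HTTP requests to your tunnel
- Inspect request/response headers and bodies
- Replay failed requests

Use it to debug OAuth redirects and API calls, for example to check which query parameters actually arrived at `/auth`.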
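
The captured traffic can also be filtered from a script. A minimal sketch, assuming Node 18+, that the agent exposes `http://127.0.0.1:4040/api/requests/http`, and that each entry has `request.method`, `request.uri`, and `response.status_code` (verify the shape against the ngrok docs). The helper names are hypothetical.

```javascript
// Assumption: default local address of the ngrok captured-requests API
const NGROK_REQUESTS_API = 'http://127.0.0.1:4040/api/requests/http';

// Hypothetical helper: one summary line per request that returned 4xx or 5xx
function summarizeFailures(payload) {
  return (payload.requests || [])
    .filter((r) => r.response && r.response.status_code >= 400)
    .map((r) => `${r.response.status_code} ${r.request.method} ${r.request.uri}`);
}

// Hypothetical helper: read from the running ngrok agent (not called in this sample)
async function listFailures() {
  const res = await fetch(NGROK_REQUESTS_API);
  if (!res.ok) throw new Error(`ngrok API returned ${res.status}`);
  return summarizeFailures(await res.json());
}

// Hand-written sample payload in the assumed response shape
const sampleRequests = {
  requests: [
    { request: { method: 'GET', uri: '/' }, response: { status_code: 200 } },
    { request: { method: 'GET', uri: '/auth' }, response: { status_code: 500 } }
  ]
};
console.log(summarizeFailures(sampleRequests).join('\n')); // prints "500 GET /auth"
```

Captured `/auth` URIs can contain OAuth authorization codes, so avoid pasting this output into shared logs.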

## Resources

- **Testing guide**: https://developers.zoom.us/docs/zoom-apps/guides/testing/
- **ngrok docs**: https://ngrok.com/docs
