---
title: "Forum-Derived Top Questions (Zoom Apps)"
---

# Forum-Derived Top Questions (Zoom Apps)

This is a checklist of the most common forum questions about the **Zoom Apps SDK**.

## Fast Routing Questions (Ask First)

- Running context: `inMeeting`, `inMainClient`, `inWebinar`, `inImmersive`, etc.
- SDK loading style: **NPM import** vs **CDN** (`window.zoomSdk`)
- Marketplace config: domain allowlist, scopes, and required capabilities
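
Some of these answers can be collected from inside the app. A minimal sketch, assuming `sdk.config()` resolves with `runningContext` and `unsupportedApis` fields (verify against your SDK version); `collectRoutingInfo` is a hypothetical helper, and the CDN-vs-NPM check is only a heuristic.

```javascript
// Hypothetical helper: gathers routing details to paste into a forum reply.
// `sdk` is the SDK object, `configOptions` is passed to config() unchanged.
async function collectRoutingInfo(sdk, configOptions, globalObj = globalThis) {
  // Assumption: config() resolves with runningContext and unsupportedApis.
  const result = await sdk.config(configOptions);

  return {
    runningContext: result.runningContext,
    // Heuristic: if the object is the zoomSdk global, treat it as CDN-loaded.
    loadingStyle: globalObj.zoomSdk === sdk ? "CDN" : "NPM",
    // Fall back to an empty list when the field is absent.
    unsupportedApis: result.unsupportedApis ?? [],
  };
}
```

This does not read the domain allowlist or scopes, so confirm those in the Marketplace config.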

## “App won’t load / blank panel”

Most common causes:
- app domain missing from the Marketplace domain allowlist
- running the app in a regular browser instead of the Zoom client (needs a preview/demo mode)
- mixed content being blocked, or a dev tunnel not served over HTTPS
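
The allowlist and HTTPS causes can be checked before opening the Zoom client. A minimal sketch: `findLoadProblems` and the example URLs are hypothetical.

```javascript
// Hypothetical preflight: flags non-HTTPS URLs and hosts missing from the allowlist.
function findLoadProblems(appUrl, resourceUrls, allowlist) {
  const problems = [];

  for (const raw of [appUrl, ...resourceUrls]) {
    // Relative resource paths resolve against the app URL.
    const url = new URL(raw, appUrl);

    if (url.protocol !== "https:") {
      problems.push(`not HTTPS: ${url.href}`);
    }
    if (!allowlist.includes(url.hostname)) {
      problems.push(`not in allowlist: ${url.hostname}`);
    }
  }
  return problems;
}

// Placeholder URLs for illustration only.
console.log(
  findLoadProblems(
    "https://myapp.example.com/",
    ["/main.js", "http://cdn.example.net/lib.js"],
    ["myapp.example.com"]
  )
);
```

Here the app URL and `/main.js` pass, while the `http://` script is reported twice: once as non-HTTPS and once as missing from the allowlist.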

## “zoomSdk redeclaration” (CDN)

Common failure:
- declaring `let zoomSdk = ...` when the CDN script already defines `window.zoomSdk`

Answer pattern:
- use a different name (`const sdk = window.zoomSdk`) or switch to the NPM import
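
A minimal sketch of the CDN fix, which also fails loudly when the script has not loaded. `getZoomSdk` is a hypothetical helper, and the NPM package name in the comment is an assumption to confirm against your project.

```javascript
// Avoid: `let zoomSdk = window.zoomSdk;` at the top level of a classic script,
// since the name can collide with the global the CDN script defines.

// Hypothetical helper: reads the CDN global under a different local name.
// In a browser page, globalThis is window.
function getZoomSdk(globalObj = globalThis) {
  const sdk = globalObj.zoomSdk;
  if (!sdk) {
    throw new Error("window.zoomSdk is missing: load the CDN script first");
  }
  return sdk;
}

// CDN usage:  const sdk = getZoomSdk();
// NPM alternative (assumed package name, drop the CDN script tag):
//   import zoomSdk from "@zoom/appssdk";
```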

## Auth Confusion

Common asks:
- “Do I use OAuth redirects?”
- “How does In-Client OAuth work?”

Answer pattern:
- explain In-Client OAuth (PKCE) and the required scopes
- distinguish it from the REST API OAuth flows
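
The PKCE part can be illustrated with a minimal Node.js sketch that builds a verifier/challenge pair using the RFC 7636 `S256` method. The function names are hypothetical, and using `S256` is an assumption; confirm the challenge method your Zoom flow expects.

```javascript
const { createHash, randomBytes } = require("node:crypto");

// S256 (assumed method): base64url-encoded SHA-256 digest of the verifier.
function challengeFromVerifier(codeVerifier) {
  return createHash("sha256").update(codeVerifier).digest("base64url");
}

// Hypothetical helper: creates the values for one authorization attempt.
function createPkceSession() {
  // 32 random bytes encode to 43 characters, the RFC 7636 minimum length.
  const codeVerifier = randomBytes(32).toString("base64url");

  return {
    codeVerifier, // keep server-side until the token exchange
    codeChallenge: challengeFromVerifier(codeVerifier), // safe to send to the client
    state: randomBytes(16).toString("hex"), // compare when the code comes back
  };
}
```

The challenge goes out with the authorization request, and the verifier is only revealed when exchanging the code for tokens, so an intercepted code cannot be redeemed on its own.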

