# SDK Version Migration

Notes on upgrading @zoom/appssdk versions and handling deprecations.

## Current Version

**Recommended:** `@zoom/appssdk` v0.16.26+ (latest stable)

```json
{
  "dependencies": {
    "@zoom/appssdk": "^0.16.26"
  }
}
```

## Version Pinning Strategy

| Strategy | package.json | Risk | Use When |
|----------|-------------|------|----------|
| **Exact** | `"0.16.26"` | Lowest | Production apps, critical stability |
| **Patch** | `"~0.16.26"` | Low | Most apps |
| **Minor** | `"^0.16.26"` | Medium | Active development |
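
npm's caret operator locks the left-most non-zero component, so on a `0.x` package it does not allow minor bumps. A minimal sketch of that rule, assuming plain `major.minor.patch` versions with no prerelease tags; `upperBound` is a hypothetical helper for illustration, not part of npm or the SDK:

```javascript
// Hypothetical helper: returns the exclusive upper bound of an npm range.
// Assumption: the range is a full x.y.z version with an optional ~ or ^ prefix.
function upperBound(range) {
  const op = /^[~^]/.test(range) ? range[0] : '';
  const [major, minor, patch] = range.slice(op.length).split('.').map(Number);

  // Tilde: patch updates only
  if (op === '~') return `${major}.${minor + 1}.0`;

  // Caret: the left-most non-zero component stays fixed
  if (op === '^') {
    if (major > 0) return `${major + 1}.0.0`;
    if (minor > 0) return `0.${minor + 1}.0`;
  }

  // Exact pins (and ^0.0.x) match a single patch version
  return `${major}.${minor}.${patch + 1}`;
}

console.log(upperBound('~0.16.26')); // 0.17.0
console.log(upperBound('^0.16.26')); // 0.17.0
console.log(upperBound('^1.2.3'));   // 2.0.0
```

In practice, moving to a 0.17.x release requires editing `package.json` whichever of the three strategies you use.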

## Checking API Availability at Runtime

Not every API is available in every Zoom client version. Check support at runtime before calling one:

```javascript
const { supportedApis } = await zoomSdk.getSupportedJsApis();

// Check before using an API
if (supportedApis.includes('authorize')) {
  // Safe to use In-Client OAuth
  await zoomSdk.authorize({...});
} else {
  // Fall back to web redirect OAuth
  window.location.href = '/install';
}
```

Also check `unsupportedApis` after `config()`:

```javascript
const config = await zoomSdk.config({
  // 'newFeature' is a placeholder for any recently added API
  capabilities: ['authorize', 'getMeetingContext', 'newFeature'],
  version: '0.16'
});

if (config.unsupportedApis.includes('newFeature')) {
  console.log('newFeature not available in this client version');
  // Degrade gracefully: hide or disable the UI that depends on it
}
```
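
With more than a few capabilities, it can be simpler to turn `unsupportedApis` into a flag map once and read it throughout the UI. A minimal sketch, assuming `unsupportedApis` is an array of API names; `buildFeatureFlags` is a hypothetical helper and the input below is made up:

```javascript
// Hypothetical helper: maps each requested capability to true (usable) or false.
// Assumption: unsupportedApis is an array of API name strings.
function buildFeatureFlags(requested, unsupportedApis = []) {
  const unsupported = new Set(unsupportedApis);
  return Object.fromEntries(
    requested.map((name) => [name, !unsupported.has(name)])
  );
}

// Made-up input standing in for config.unsupportedApis
const flags = buildFeatureFlags(
  ['authorize', 'getMeetingContext', 'newFeature'],
  ['newFeature']
);

console.log(flags.authorize);  // true
console.log(flags.newFeature); // false
```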

## Config Version Parameter

The `version` parameter in `config()` indicates which SDK API version you expect:

```javascript
await zoomSdk.config({
  capabilities: [...],
  version: '0.16'  // API version, not NPM package version
});
```

This helps Zoom maintain backward compatibility. Use the latest supported version.

## Sample App SDK Versions

Status of official sample repositories:

| Repository | SDK Version | Status | Notes |
|-----------|-------------|--------|-------|
| zoomapps-sample-js | ^0.16.26 | Current | Best reference |
| zoomapps-advancedsample-react | 0.16.0 | Outdated | Works but update recommended |
| zoomapps-customlayout-js | ^0.16.8 | Outdated | Layers API may differ |
| zoomapps-texteditor-vuejs | ^0.16.7 | Outdated | Y.js pattern still valid |
| zoomapps-serverless-vuejs | ^0.16.21 | Slightly outdated | Firebase pattern still valid |
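
Before copying from a sample, you can compare its declared version with the recommended one. A minimal sketch, assuming plain `major.minor.patch` versions; `isBehind` is a hypothetical helper that looks only at the declared base version, not at what a lockfile resolved:

```javascript
const RECOMMENDED = '0.16.26';

// Hypothetical helper: true if the declared base version is older than `recommended`.
// Assumption: x.y.z versions with an optional ~ or ^ prefix, no prerelease tags.
function isBehind(declared, recommended = RECOMMENDED) {
  const parse = (v) => v.replace(/^[~^]/, '').split('.').map(Number);
  const a = parse(declared);
  const b = parse(recommended);

  // Compare numerically so that 8 sorts before 26
  for (let i = 0; i < 3; i++) {
    if (a[i] !== b[i]) return a[i] < b[i];
  }
  return false;
}

console.log(isBehind('^0.16.26')); // false
console.log(isBehind('^0.16.8'));  // true
```

A range such as `^0.16.8` also admits 0.16.26, so a sample may install a newer SDK than its code was written against.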

## Deprecation Pattern

Zoom typically deprecates APIs gradually:

1. The API is marked deprecated in the docs
2. Newer clients start listing it in `unsupportedApis`
3. The API stops working in later client versions

**Best practice:** Call `getSupportedJsApis()` at startup and implement a fallback for each API missing from the result.
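
One way to apply this is to choose each implementation once at startup. A minimal sketch, assuming `supportedApis` is the array from `getSupportedJsApis()`; `withFallback` and both handlers are hypothetical:

```javascript
// Hypothetical helper: picks the SDK path when supported, otherwise the fallback.
// Assumption: supportedApis is an array of API name strings.
function withFallback(supportedApis, apiName, primary, fallback) {
  // Not reported by this client: skip the SDK call entirely
  if (!supportedApis.includes(apiName)) return fallback;

  // Reported as supported: try it, and fall back if the call rejects
  return async (...args) => {
    try {
      return await primary(...args);
    } catch (err) {
      console.warn(`${apiName} failed, using fallback:`, err);
      return fallback(...args);
    }
  };
}

// Hypothetical handlers standing in for In-Client OAuth and the web redirect
const inClientLogin = async () => 'in-client';
const webLogin = async () => 'web-redirect';

const login = withFallback(['getMeetingContext'], 'authorize', inClientLogin, webLogin);
login().then(console.log); // web-redirect
```

The `catch` here treats every error the same way; a real app would likely narrow it so unrelated failures are not masked.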

## Migration Checklist

When upgrading the SDK version:

- [ ] Update `@zoom/appssdk` in package.json
- [ ] Run `npm install`
- [ ] Check the changelog for breaking changes
- [ ] Test all capabilities in the Zoom client
- [ ] Verify the `getSupportedJsApis()` result includes every API you call
- [ ] Test in both meeting and main client contexts
- [ ] Confirm the browser preview fallback still works
- [ ] Update the `version` parameter in `config()` if needed
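
The API and context checks can be scripted by recording `supportedApis` in each context after the upgrade. A minimal sketch, assuming you capture those arrays yourself; `findMissingApis`, the context labels, and the sample data are hypothetical:

```javascript
// Hypothetical helper: reports required APIs missing from each recorded context.
// Assumption: both arguments map a context label to an array of API names.
function findMissingApis(requiredByContext, supportedByContext) {
  const missing = {};
  for (const [context, required] of Object.entries(requiredByContext)) {
    // A context that was never recorded counts as supporting nothing
    const supported = new Set(supportedByContext[context] ?? []);
    const gaps = required.filter((api) => !supported.has(api));
    if (gaps.length > 0) missing[context] = gaps;
  }
  return missing;
}

// Made-up data for illustration only
const report = findMissingApis(
  { meeting: ['getMeetingContext', 'newFeature'], mainClient: ['authorize'] },
  { meeting: ['getMeetingContext'], mainClient: ['authorize'] }
);

console.log(JSON.stringify(report)); // {"meeting":["newFeature"]}
```

An empty object means every required API was reported in every context you tested.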

## Resources

- **NPM package**: https://www.npmjs.com/package/@zoom/appssdk
- **Changelog**: https://github.com/zoom/appssdk/releases
