# zoom-mcp RUNBOOK — 5-Minute Preflight

Quick diagnostic checklist before using the Zoom MCP server.

## Preflight Checklist

**1. Token exported for the bundled connector?**
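```bash
# Each line prints "set" if the variable is non-empty, or a blank line otherwise.
# The token value itself is never printed.
echo "${ZOOM_MCP_ACCESS_TOKEN:+set}"
echo "${ZOOM_DOCS_MCP_ACCESS_TOKEN:+set}"
```
If either command prints a blank line, export the corresponding token by following [concepts/oauth-setup.md](concepts/oauth-setup.md).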
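
A shell variable can be set without being exported, in which case a client launched from that
shell never sees it. A minimal sketch that checks the exported environment and names what is
missing (`check_tokens` is a hypothetical helper, not part of the plugin):

```bash
# check_tokens is a hypothetical helper. Usage: check_tokens VAR_NAME...
# Prints "missing: NAME" per unexported or empty variable; returns 1 if any are missing.
check_tokens() {
  local name rc=0
  for name in "$@"; do
    # printenv only sees exported variables; the value is tested, never displayed.
    if [ -z "$(printenv "$name")" ]; then
      echo "missing: $name"
      rc=1
    fi
  done
  return "$rc"
}

check_tokens ZOOM_MCP_ACCESS_TOKEN ZOOM_DOCS_MCP_ACCESS_TOKEN \
  || echo "Export the tokens listed above, then restart Claude Code."
```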

**2. Tool discovery working?**
- Confirm the client can see `recordings_list`, `search_meetings`, `get_meeting_assets`,
  and `get_recording_resource`.
- For the dedicated Zoom Docs server, confirm the client can see `create_file_with_content`
  and `get_file_content`.
- If your client exposes raw protocol inspection, verify `tools/list` succeeds.
- Compare the visible tools with [references/tools.md](references/tools.md).
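
The comparison can be scripted if your client lets you save the raw `tools/list` response. A
rough sketch, assuming the response is JSON with one `"name"` field per tool; `check_tools` and
the file name `tools-list.json` are hypothetical:

```bash
# check_tools is a hypothetical helper. Usage: check_tools FILE TOOL...
# Prints "missing: TOOL" per tool name absent from FILE; returns 1 if any are missing.
check_tools() {
  local file="$1" tool rc=0
  shift
  for tool in "$@"; do
    # Text match on "name": "<tool>", tolerating whitespace around the colon.
    if ! grep -Eq "\"name\"[[:space:]]*:[[:space:]]*\"${tool}\"" "$file"; then
      echo "missing: $tool"
      rc=1
    fi
  done
  return "$rc"
}

# Assumption: tools-list.json holds a saved tools/list response from the main server.
if [ -f tools-list.json ]; then
  check_tools tools-list.json recordings_list search_meetings \
    get_meeting_assets get_recording_resource \
    || echo "Check which MCP server the client is connected to."
fi
```

For the Zoom Docs server, save its own response and pass `create_file_with_content` and
`get_file_content` instead. This is a text match rather than a JSON parse, and a paginated
response needs all of its pages in the file.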

**3. Correct OAuth scopes on the token?**

Minimum Zoom MCP scopes for this guide:
- `ai_companion:read:search`: Search across Zoom Meeting, Zoom Chat, and Zoom Doc
- `meeting:read:search`: Search and view meetings
- `meeting:read:assets`: View a meeting's assets
- `cloud_recording:read:list_user_recordings`: List all cloud recordings for a user
- `cloud_recording:read:content`: Read recording content

Minimum Zoom Docs MCP scopes:
- `docs:write:import`: Create a new file by import
- `docs:read:export`: Read file content in Markdown format

Whiteboard uses a separate scope set. See [whiteboard/SKILL.md](whiteboard/SKILL.md).
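
To check a token against these lists, one option is to compare them with the scopes granted at
authorization time. A minimal sketch, assuming you copied a space-separated `scope` value from
the OAuth token response into `GRANTED_SCOPES`; that variable and `missing_scopes` are
hypothetical names:

```bash
# missing_scopes is a hypothetical helper. Usage: missing_scopes "GRANTED" REQUIRED...
# Prints each required scope absent from GRANTED; returns 1 if any are missing.
missing_scopes() {
  # Pad with spaces so only whole scope names match, never substrings.
  local granted=" $1 " scope rc=0
  shift
  for scope in "$@"; do
    case "$granted" in
      *" $scope "*) ;;
      *) echo "$scope"; rc=1 ;;
    esac
  done
  return "$rc"
}

# Assumption: GRANTED_SCOPES is a space-separated scope list for the main server's token.
missing_scopes "${GRANTED_SCOPES:-}" \
  ai_companion:read:search meeting:read:search meeting:read:assets \
  cloud_recording:read:list_user_recordings cloud_recording:read:content \
  || echo "Add the scopes listed above and mint a new user token."
```

For the Docs token, pass `docs:write:import` and `docs:read:export` as the required scopes.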

**4. AI Companion features enabled?**

Go to Zoom web portal → **Admin → Account Management → Account Settings → AI Companion**.
Confirm **Smart Recording** and **Meeting Summary** are enabled. Semantic search, meeting
assets, and transcript-rich recording content rely on them to return useful results.

## Quick Fixes

| Symptom | Likely cause | Fix |
|---------|-------------|-----|
| `-32001 Access token is required` | Token env var missing or empty | Export `ZOOM_MCP_ACCESS_TOKEN` (or `ZOOM_DOCS_MCP_ACCESS_TOKEN` for the Docs server), then restart Claude Code |
| `-32001 Invalid access token, does not contain scopes:[meeting:read:search]` | Missing semantic-search scope | Add `meeting:read:search` and mint a new user token |
| `-32001 Invalid access token, does not contain scopes:[meeting:read:assets,...]` | Missing meeting-assets scope | Add `meeting:read:assets` and mint a new user token |
| `-32001 Invalid access token, does not contain scopes:[cloud_recording:read:list_user_recordings,...]` | Missing recordings-list scope | Add `cloud_recording:read:list_user_recordings` and mint a new user token |
| `-32001 Invalid access token, does not contain scopes:[cloud_recording:read:content]` | Missing recording-content scope | Add `cloud_recording:read:content` and mint a new user token |
| `-32602 Can not found tool: ... in this MCP Server` | Connected to the wrong MCP server endpoint, or wrong tool name | Re-run `tools/list` and use the current tool names for the active MCP server |
| `-32603 Call handle error` | Missing required parameters or server-side call handling failure | Re-check required arguments against the live schema and retry |
| `Upstream API returned error status code: 400 ... invalid param` | Invalid parameter value passed through to the underlying Zoom API | Fix the specific argument value, such as `parent_id` for Docs creation on the dedicated Docs server |
| Search returns no useful meeting content | AI Companion features missing or data not indexed | Enable Smart Recording + Meeting Summary, widen the search window, or fall back to `recordings_list` |
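
The error rows of this table can be condensed into a lookup for pasted messages. A minimal
sketch, assuming the messages match the wording shown above; `triage_mcp_error` is a
hypothetical helper, and it reports only the first scope listed, as the table's fixes do:

```bash
# triage_mcp_error is a hypothetical helper. Usage: triage_mcp_error "ERROR MESSAGE"
# Assumption: the message wording matches the Quick Fixes table.
triage_mcp_error() {
  local scope
  case "$1" in
    *"Access token is required"*)
      echo "export the token, then restart Claude Code" ;;
    *"does not contain scopes:"*)
      # Capture the text after "scopes:[" up to the first comma or closing bracket.
      scope=$(printf '%s\n' "$1" | sed -n 's/.*scopes:\[\([^],]*\).*/\1/p')
      echo "add $scope and mint a new user token" ;;
    *"Can not found tool"*)
      echo "re-run tools/list and use the current tool names" ;;
    *"Call handle error"*)
      echo "re-check required arguments against the live schema" ;;
    *"invalid param"*)
      echo "fix the argument value passed to the Zoom API" ;;
    *)
      echo "no matching quick fix" ;;
  esac
}

triage_mcp_error '-32001 Invalid access token, does not contain scopes:[meeting:read:search]'
# prints: add meeting:read:search and mint a new user token
```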

## Auth Reality Check

User OAuth is the documented auth path for Zoom MCP content tools in this plugin.
Do not rely on Server-to-Server OAuth; it is not a supported MCP auth model here.

## Where to Get Help

- Developer forum: https://devforum.zoom.us/
- Zoom support: https://support.zoom.com/
- MCP protocol docs: https://modelcontextprotocol.io/
