---
name: zoom-mcp
description: Guidance for the bundled Zoom MCP connectors. Use after routing to an MCP workflow when planning or troubleshooting tool-based access to meetings, recordings, meeting assets, or transcripts. Route Zoom Docs requests to the dedicated Docs MCP server and Whiteboard-specific requests to `zoom-mcp/whiteboard`.
user-invocable: false
triggers:
  - "zoom mcp"
  - "zoom mcp server"
  - "zoom mcp tools"
  - "zoom tools/list"
  - "zoom tools/call"
  - "ai companion transcript"
  - "agentic retrieval"
  - "zoom semantic meeting search"
  - "zoom search meetings by content"
  - "zoom meeting assets mcp"
  - "zoom recording resource mcp"
  - "zoom docs via mcp"
  - "zoom transcript via mcp"
  - "meeting transcript via mcp"
---

# Zoom MCP

Guidance for the Zoom MCP connectors bundled with this Claude plugin. Start with `design-mcp-workflow` or [setup-zoom-mcp](../setup-zoom-mcp/SKILL.md), then route here for tool-surface details, auth expectations, and MCP-specific constraints.

## Zoom MCP Server

This plugin bundles Zoom's hosted MCP server at `mcp-us.zoom.us` for AI-agent access to:

- semantic meeting search
- meeting-linked asset retrieval
- recording resource retrieval

Zoom Docs are exposed through a separate bundled server, `zoom-docs-mcp` at `mcp.zoom.us`,
which is purpose-built for Zoom Docs creation and retrieval.

Current tool names from the main Zoom MCP server:

- `get_meeting_assets`
- `search_meetings`
- `get_recording_resource`
- `recordings_list`

Some MCP clients namespace server tools in the UI, for example `zoom-mcp:recordings_list`.
Treat the raw tool names above as authoritative.
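
When comparing a UI label against the raw names, it can help to strip the namespace first. This is
a minimal sketch, assuming the client uses a `server:tool` format like the example above (other
clients may use a different separator); `raw_tool_name` is a hypothetical helper.

```bash
# Hypothetical helper: print the raw tool name, dropping an optional "server:" prefix.
# Assumption: the client separates the namespace from the tool name with a colon.
raw_tool_name() {
  printf '%s\n' "${1##*:}"
}

raw_tool_name "zoom-mcp:recordings_list"   # prints: recordings_list
raw_tool_name "search_meetings"            # prints: search_meetings
```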

Zoom Docs-specific MCP work should use the dedicated `zoom-docs-mcp` server.

Whiteboard-specific MCP work is covered by the dedicated skill
[whiteboard/SKILL.md](whiteboard/SKILL.md).

## Quick Start

**1. Export the token expected by the bundled connector:**

```bash
export ZOOM_MCP_ACCESS_TOKEN="your_zoom_user_oauth_access_token"
```

**2. Enable or restart the plugin so Claude reloads the bundled MCP server definition with the exported token.**

**3. Verify discovery:**
- Confirm the client can see `recordings_list`, `search_meetings`, `get_meeting_assets`,
  and `get_recording_resource`.
- If the client exposes raw protocol inspection, `tools/list` is the authoritative discovery source.
- The current catalog is documented in [references/tools.md](references/tools.md).
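
The discovery check can be scripted against a captured `tools/list` response. This is a rough
sketch, assuming the response follows the generic MCP shape (`result.tools[].name`);
`missing_tools` is a hypothetical helper and the sample response is illustrative, not real server output.

```bash
# Hypothetical helper: print each expected tool that is absent from a tools/list response.
# Assumption: tools appear as {"name": "..."} entries. This is a string match, not a JSON parser.
missing_tools() {
  compact=$(printf '%s' "$1" | tr -d ' \t\n')   # remove whitespace so spacing does not matter
  for tool in recordings_list search_meetings get_meeting_assets get_recording_resource; do
    case "$compact" in
      *"\"name\":\"$tool\""*) ;;                # found: print nothing
      *) printf '%s\n' "$tool" ;;
    esac
  done
}

# Illustrative response that exposes only two of the four tools.
sample='{"jsonrpc":"2.0","id":1,"result":{"tools":[{"name": "recordings_list"},{"name": "search_meetings"}]}}'
missing_tools "$sample"   # prints get_meeting_assets, then get_recording_resource
```

Empty output means all four expected tools were discovered.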

**4. Run the first useful call:**
```text
recordings_list
  userId: "me"
  from: "2026-03-01"
  to: "2026-03-06"
  page_size: 10
```
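
The shorthand above corresponds to a JSON-RPC `tools/call` request that the client normally builds
for you. The sketch below shows one plausible wire form, assuming the generic MCP envelope and that
`page_size` is sent as a number; `recordings_list_request` is a hypothetical helper.

```bash
# Hypothetical helper: build a tools/call body for recordings_list.
# Arguments: request id, userId, from, to, page_size.
# Assumptions: page_size is numeric and the string values need no JSON escaping.
recordings_list_request() {
  printf '{"jsonrpc":"2.0","id":%d,"method":"tools/call","params":{"name":"recordings_list","arguments":{"userId":"%s","from":"%s","to":"%s","page_size":%d}}}\n' \
    "$1" "$2" "$3" "$4" "$5"
}

recordings_list_request 1 "me" "2026-03-01" "2026-03-06" 10
```

Check the argument types against the input schema returned by `tools/list` before relying on them.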

## Critical Notes

**1. User OAuth is the documented execution path**

Use a **General app** with **user-level OAuth** for Zoom MCP tool calls in this plugin.
Do not treat Server-to-Server OAuth as a supported MCP auth model here.

**2. Zoom MCP uses MCP-specific granular scopes**

The Zoom MCP scope set differs from the older, broad REST scopes.
The key scopes for the main Zoom MCP server are:

| Scope | Grants |
|-------|--------|
| `ai_companion:read:search` | Search across Zoom Meeting, Zoom Chat, and Zoom Doc, returning the results most relevant to the query |
| `meeting:read:search` | Search and view meetings |
| `meeting:read:assets` | View a meeting's assets |
| `cloud_recording:read:list_user_recordings` | List all cloud recordings for a user |
| `cloud_recording:read:content` | Read recording content |
| `docs:write:import` | Create a new file by import |
| `docs:read:export` | Read file content in Markdown format |

For Zoom Docs MCP specifically, the official docs page lists `docs:write:import` and
`docs:read:export` as the granular scopes for the documented tools.
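
A quick way to catch scope gaps before calling a tool is to compare granted scopes with required
ones. This is a minimal sketch, assuming the granted scopes are available as a space-delimited
string (the OAuth 2.0 convention); `missing_scopes` is a hypothetical helper and the granted
value is illustrative.

```bash
# Hypothetical helper: print each required scope that is not in the granted list.
# Arguments: space-delimited granted scopes (assumed format), then the required scopes.
missing_scopes() {
  granted=" $1 "   # pad with spaces so only whole scope names match
  shift
  for scope in "$@"; do
    case "$granted" in
      *" $scope "*) ;;
      *) printf '%s\n' "$scope" ;;
    esac
  done
}

# Illustrative token that lacks both recording scopes.
missing_scopes "meeting:read:search meeting:read:assets" \
  meeting:read:search meeting:read:assets \
  cloud_recording:read:list_user_recordings cloud_recording:read:content
```

The example prints the two `cloud_recording` scopes, which would need to be added to the app and
authorized before the recording tools can work.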

**3. AI Companion features are feature prerequisites, not scope substitutes**

Semantic meeting search, meeting assets, and recording-content retrieval depend on account
features such as **Smart Recording** and **Meeting Summary** for useful results. These feature
settings do not replace the required OAuth scopes.

**4. Whiteboard is a separate MCP surface**

The Zoom MCP endpoint and the Whiteboard MCP endpoint are separate. Route Whiteboard-specific
requests to [whiteboard/SKILL.md](whiteboard/SKILL.md).

**5. Use REST for deterministic meeting CRUD**

The current Zoom MCP tool surface does not expose deterministic
meeting create, update, or delete tools. If the user needs explicit meeting CRUD operations,
route to [../rest-api/SKILL.md](../rest-api/SKILL.md).
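
The routing rules in these notes can be summarized as a small lookup. This is a sketch only:
`route_request` is a hypothetical helper, and the resource and action labels are invented for
illustration rather than taken from any Zoom API.

```bash
# Hypothetical helper: map a (resource, action) pair to the surface that should handle it.
# The labels (meeting, recording, doc, whiteboard, and the actions) are assumptions.
route_request() {
  case "$1:$2" in
    meeting:create|meeting:update|meeting:delete) echo "rest-api" ;;            # no CRUD tools in MCP
    meeting:search|meeting:assets)                echo "zoom-mcp" ;;
    recording:list|recording:resource)            echo "zoom-mcp" ;;
    doc:create|doc:read)                          echo "zoom-docs-mcp" ;;
    whiteboard:*)                                 echo "zoom-mcp/whiteboard" ;; # separate endpoint
    *)                                            echo "unknown" ;;
  esac
}

route_request meeting delete   # prints: rest-api
route_request meeting search   # prints: zoom-mcp
```

Listing the supported actions explicitly keeps an unsupported request from falling through to the
main MCP server by default.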

## Server Endpoints

Main Zoom MCP server:

| Transport | URL |
|-----------|-----|
| Streamable HTTP (recommended) | `https://mcp-us.zoom.us/mcp/zoom/streamable` |
| SSE (fallback) | `https://mcp-us.zoom.us/mcp/zoom/sse` |

Dedicated Docs MCP server:

| Transport | URL |
|-----------|-----|
| Streamable HTTP (recommended) | `https://mcp.zoom.us/mcp/docs/streamable` |
| SSE (fallback) | `https://mcp.zoom.us/mcp/docs/sse` |

Dedicated Whiteboard MCP skill:
- [whiteboard/SKILL.md](whiteboard/SKILL.md)
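
To test reachability and auth outside the client, one option is to send an MCP `initialize`
request directly. This is a minimal sketch based on the generic MCP Streamable HTTP transport;
the `clientInfo` values are placeholders, and `endpoint_url` and
`probe_initialize` are hypothetical helpers.

```bash
# Hypothetical helper: print the URL for a server (zoom|docs) and transport (streamable|sse).
endpoint_url() {
  case "$1" in
    zoom) base="https://mcp-us.zoom.us/mcp/zoom" ;;
    docs) base="https://mcp.zoom.us/mcp/docs" ;;
    *) echo "unknown server: $1" >&2; return 1 ;;
  esac
  printf '%s/%s\n' "$base" "${2:-streamable}"   # default to the recommended transport
}

# Hypothetical helper: POST an initialize request and show the status line, headers, and body.
# clientInfo values are placeholders.
probe_initialize() {
  curl -sS -i -X POST "$(endpoint_url zoom streamable)" \
    -H "Authorization: Bearer ${ZOOM_MCP_ACCESS_TOKEN:?export the token first}" \
    -H "Content-Type: application/json" \
    -H "Accept: application/json, text/event-stream" \
    -d '{"jsonrpc":"2.0","id":1,"method":"initialize","params":{"protocolVersion":"2025-06-18","capabilities":{},"clientInfo":{"name":"zoom-mcp-probe","version":"0.1.0"}}}'
}

endpoint_url docs sse   # prints: https://mcp.zoom.us/mcp/docs/sse
```

Run `probe_initialize` after exporting the token; a `401 Unauthorized` status points to a missing
or rejected bearer token.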

## Search and Retrieval Model

`search_meetings` uses AI Companion retrieval rather than a plain metadata filter. Treat the
live MCP server as authoritative for response schema and scope behavior.

Two result families matter most:

- **Recap-oriented results**: AI summary, meeting-linked documents, recordings, and related assets
- **Recording-oriented results**: cloud recording references and transcript-capable resources

Use [examples/transcript-retrieval.md](examples/transcript-retrieval.md) for the main retrieval
workflow.

## Tool Catalog

| Tool | Key Parameters | Required Scope |
|------|---------------|----------------|
| `get_meeting_assets` | `meetingId`* | `meeting:read:assets` |
| `search_meetings` | `q`, `from`, `to`, `page_size`, `next_page_token` | `meeting:read:search` |
| `get_recording_resource` | `meetingId`*, `types`, `clip_num`, `play_time`, `raw_passcode`, `encode_passcode` | `cloud_recording:read:content` |
| `recordings_list` | `userId`*, `from`, `to`, `meeting_id`, `trash`, `trash_type`, `page_size`, `next_page_token` | `cloud_recording:read:list_user_recordings` |

\* Required parameter

Full parameter and output guidance: [references/tools.md](references/tools.md)
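
Both `search_meetings` and `recordings_list` accept `next_page_token`, which suggests token-based
pagination. The loop below is a sketch of that pattern; `fetch_page` is a hypothetical offline stub
whose output format, tokens, and IDs are invented stand-ins for a real tool call and response parsing.

```bash
# Hypothetical stub: given a page token, print "<next token or END> <id> <id> ...".
# A real version would call the tool with next_page_token and parse the response.
fetch_page() {
  case "$1" in
    "")   echo "tok2 rec-1 rec-2" ;;   # first page: no token sent
    tok2) echo "END rec-3" ;;          # last page: END marks "no next token"
  esac
}

# Hypothetical helper: follow tokens until the last page, printing one ID per line.
list_all() {
  token=""
  while :; do
    set -- $(fetch_page "$token")      # intentional word splitting into fields
    [ "$#" -gt 0 ] || return 1         # stop on an empty or failed page
    token=$1
    shift
    for id in "$@"; do printf '%s\n' "$id"; done
    if [ "$token" = "END" ]; then break; fi
  done
}

list_all   # prints rec-1, rec-2, rec-3 on separate lines
```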

## Key Workflows

**Search meeting content, then retrieve assets:**
```text
search_meetings
  q: "Q4 planning discussion"
  from: "2026-03-01"
  to: "2026-03-06"
→ choose a returned meeting
→ get_meeting_assets  meetingId: "MEETING_ID_OR_UUID"
```
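
Because `q` is free text, it needs JSON escaping when the request is built by hand. This is a
minimal sketch, assuming the generic MCP `tools/call` envelope and a single-line query;
`json_escape` and `search_request` are hypothetical helpers.

```bash
# Hypothetical helper: escape backslashes first, then double quotes.
# Assumption: the input has no newlines or other control characters.
json_escape() {
  printf '%s\n' "$1" | sed -e 's/\\/\\\\/g' -e 's/"/\\"/g'
}

# Hypothetical helper: build a search_meetings call. Arguments: q, from, to.
search_request() {
  printf '{"jsonrpc":"2.0","id":1,"method":"tools/call","params":{"name":"search_meetings","arguments":{"q":"%s","from":"%s","to":"%s"}}}\n' \
    "$(json_escape "$1")" "$2" "$3"
}

search_request 'Q4 "planning" discussion' "2026-03-01" "2026-03-06"
```

For arbitrary input, a real JSON encoder is safer than this two-rule escape.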

**List recordings, then retrieve recording resources:**
```text
recordings_list
  userId: "me"
  from: "2026-03-01"
  to: "2026-03-06"
→ choose a recording target
→ get_recording_resource  meetingId: "MEETING_UUID_OR_RECORDING_ID"
```
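
Both workflows share one shape: a discovery call, a chosen identifier, then a retrieval call. The
second step can be sketched as follows, assuming the generic MCP `tools/call` envelope and that
`meetingId` is sent as a string; `follow_up_request` is a hypothetical helper.

```bash
# Hypothetical helper: build the retrieval call that follows a discovery tool.
# Arguments: discovery tool name, identifier chosen from that tool's results.
# Assumption: meetingId is passed as a JSON string and needs no escaping.
follow_up_request() {
  case "$1" in
    search_meetings) tool="get_meeting_assets" ;;
    recordings_list) tool="get_recording_resource" ;;
    *) echo "no follow-up tool for: $1" >&2; return 1 ;;
  esac
  printf '{"jsonrpc":"2.0","id":2,"method":"tools/call","params":{"name":"%s","arguments":{"meetingId":"%s"}}}\n' \
    "$tool" "$2"
}

follow_up_request recordings_list "MEETING_UUID_OR_RECORDING_ID"
```

Taking the identifier from the discovery results, rather than typing it in, lowers the chance of a
`404` on the retrieval call.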

**Create or fetch a Zoom Doc:**
- Use the dedicated `zoom-docs-mcp` server rather than the main `zoom-mcp` server.
- The official Zoom Docs MCP page documents these tools:
  - `create_file_with_content`
  - `get_file_content`

## Error Reference

| Code | Meaning | Fix |
|------|---------|-----|
| `401 Unauthorized` | Missing or rejected bearer token at the endpoint | Set `ZOOM_MCP_ACCESS_TOKEN`, then restart Claude or re-enable the plugin |
| `-32001 Invalid access token` | Token expired, malformed, or missing required scopes | Refresh OAuth token and verify the MCP-specific scopes |
| `-32602 Can not found tool` | Requested tool name is not exposed by the active MCP server | Re-run `tools/list` and use the current tool names for that endpoint |
| `404` | Possible downstream resource-not-found response | Re-discover the target with `search_meetings` or `recordings_list` |

Full error reference: [references/error-codes.md](references/error-codes.md)
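
The error table can be turned into a simple triage step. This is a sketch with a hypothetical
`suggest_fix` helper, assuming the caller has already extracted the code and message from the
response. It also checks the message for `-32602`, because JSON-RPC 2.0 uses that code for
invalid parameters in general.

```bash
# Hypothetical helper: print a next action for an error. Arguments: code, message (optional).
suggest_fix() {
  case "$1:${2:-}" in
    401:*|-32001:*"Access token is required"*)
              echo "set ZOOM_MCP_ACCESS_TOKEN, then restart Claude or re-enable the plugin" ;;
    -32001:*) echo "refresh the OAuth token and verify MCP-specific scopes" ;;
    -32602:*"Can not found tool"*)
              echo "re-run tools/list and use the current tool names" ;;
    -32603:*) echo "re-check required arguments against the live schema and retry" ;;
    404:*)    echo "re-discover the target with search_meetings or recordings_list" ;;
    *)        echo "see references/error-codes.md" ;;
  esac
}

suggest_fix -32602 "Can not found tool"   # prints: re-run tools/list and use the current tool names
```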

## Documentation

### Concepts
- [concepts/mcp-architecture.md](concepts/mcp-architecture.md) — MCP protocol, hosted endpoints, discovery, and capability model
- [concepts/oauth-setup.md](concepts/oauth-setup.md) — OAuth app creation, MCP-specific scopes, AI Companion prerequisites, token lifecycle

### Examples
- [examples/transcript-retrieval.md](examples/transcript-retrieval.md) — Search/assets and recording-resource workflows
- [examples/create-zoom-doc.md](examples/create-zoom-doc.md) — Verified Zoom Docs creation flow
- [examples/search-and-act.md](examples/search-and-act.md) — Search, inspect assets, and hand off CRUD work to REST when needed
- [examples/meeting-lifecycle.md](examples/meeting-lifecycle.md) — Why meeting CRUD belongs in REST, plus the MCP-to-REST handoff pattern

### References
- [references/tools.md](references/tools.md) — Current Zoom MCP tool reference
- [references/error-codes.md](references/error-codes.md) — MCP and Zoom API errors with fixes
- [whiteboard/SKILL.md](whiteboard/SKILL.md) — Dedicated Whiteboard MCP skill

### Troubleshooting
- [troubleshooting/common-errors.md](troubleshooting/common-errors.md) — Scope failures, endpoint mixups, search/recording issues

### Operations
- [RUNBOOK.md](RUNBOOK.md) — 5-minute preflight and debugging checklist

## Related Skills

- [zoom-rest-api](../rest-api/SKILL.md) — Deterministic REST API access, including meeting CRUD
- [zoom-oauth](../oauth/SKILL.md) — OAuth implementation patterns
- [zoom-webhooks](../webhooks/SKILL.md) — Event-driven recording and meeting workflows
- [zoom-rtms](../rtms/SKILL.md) — Live media and transcript streams during active meetings
