# MCP Architecture — Zoom MCP Server

## What is MCP?

Model Context Protocol (MCP) standardizes how AI systems connect to external tools and data
sources. Zoom hosts MCP servers (called "surfaces" on this page) whose tools a client can
discover and call at runtime.

## Hosted Zoom MCP Surfaces

### Zoom MCP

| Transport | URL |
|-----------|-----|
| Streamable HTTP (recommended) | `https://mcp-us.zoom.us/mcp/zoom/streamable` |
| SSE (fallback) | `https://mcp-us.zoom.us/mcp/zoom/sse` |

### Whiteboard MCP

| Transport | URL |
|-----------|-----|
| Streamable HTTP (recommended) | `https://mcp-us.zoom.us/mcp/whiteboard/streamable` |
| SSE (fallback) | `https://mcp-us.zoom.us/mcp/whiteboard/sse` |

Whiteboard MCP is covered by the dedicated skill
[../whiteboard/SKILL.md](../whiteboard/SKILL.md).
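
The two tables share one URL pattern and one preference order, so transport selection can be
sketched as a short loop. The URLs come from the tables. The `connect` callback and both helper
names are hypothetical, and the sketch assumes your MCP client raises `ConnectionError` when a
transport is unreachable.

```python
from typing import Callable, Optional, TypeVar

T = TypeVar("T")

BASE_URL = "https://mcp-us.zoom.us/mcp"
SURFACES = ("zoom", "whiteboard")
# Preference order: Streamable HTTP first, SSE as the fallback.
TRANSPORTS = ("streamable", "sse")


def endpoints(surface: str) -> list[tuple[str, str]]:
    """Hypothetical helper: (transport, url) pairs in preference order."""
    if surface not in SURFACES:
        raise ValueError(f"unknown surface: {surface}")
    return [(t, f"{BASE_URL}/{surface}/{t}") for t in TRANSPORTS]


def connect_with_fallback(surface: str, connect: Callable[[str, str], T]) -> T:
    """Hypothetical helper: return the first connection that succeeds."""
    last_error: Optional[ConnectionError] = None
    for transport, url in endpoints(surface):
        try:
            return connect(transport, url)
        except ConnectionError as exc:
            # Assumption: `connect` signals transport failure with ConnectionError.
            last_error = exc
    raise ConnectionError(f"no transport reachable for {surface}") from last_error
```

Only transport failures trigger the fallback here. Other exceptions, such as an auth failure,
propagate to the caller because switching transports is unlikely to fix them.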

## Discovery Model

Do not hardcode tool counts in client logic; the set of tools can change on the server.

Treat the live MCP `tools/list` response as the source of truth for:
- tool names
- descriptions
- parameter schemas
- added or removed tools (found by comparing against a previous response)
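
A minimal sketch of runtime discovery follows. It uses the `tools`, `cursor`, and `nextCursor`
fields from the MCP specification. The `request` callback is hypothetical: it is assumed to send
one JSON-RPC call over an already initialized session and return the `result` object.

```python
from typing import Any, Callable, Optional

# Hypothetical callback: request(method, params) -> JSON-RPC `result` object.
Request = Callable[[str, dict[str, Any]], dict[str, Any]]


def list_all_tools(request: Request) -> dict[str, dict[str, Any]]:
    """Collect every advertised tool, keyed by name, following pagination."""
    tools: dict[str, dict[str, Any]] = {}
    cursor: Optional[str] = None
    while True:
        params = {} if cursor is None else {"cursor": cursor}
        result = request("tools/list", params)
        for tool in result["tools"]:
            tools[tool["name"]] = tool
        cursor = result.get("nextCursor")
        if cursor is None:
            return tools


def diff_tools(previous: dict, current: dict) -> tuple[list[str], list[str]]:
    """Return (added, removed) tool names between two discovery snapshots."""
    added = sorted(current.keys() - previous.keys())
    removed = sorted(previous.keys() - current.keys())
    return added, removed
```

Keying by name keeps each tool's description and parameter schema available without the client
ever depending on how many tools exist.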

## Current Capability Shape

The current Zoom MCP surface is centered on:
- semantic meeting search
- meeting asset retrieval
- recording resource retrieval
- Zoom Docs creation from Markdown

If the task requires deterministic meeting CRUD (create, read, update, delete), use the REST API
skill. Do not assume those operations exist on the current Zoom MCP surface.
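
One way to encode that rule is a small router that sends meeting CRUD to REST and uses MCP only
for tools the server actually advertises. The function name, the `resource`/`action` labels, and
the return values are illustrative assumptions, not part of any Zoom API.

```python
from typing import Collection, Optional

CRUD_ACTIONS = frozenset({"create", "read", "update", "delete"})


def choose_surface(
    resource: str,
    action: str,
    mcp_tool: Optional[str],
    discovered_tools: Collection[str],
) -> str:
    """Hypothetical router: return "rest" or "mcp" for a task."""
    # Deterministic meeting CRUD always goes to the REST API skill.
    if resource == "meeting" and action in CRUD_ACTIONS:
        return "rest"
    # Use MCP only when the needed tool appears in the live `tools/list` response.
    if mcp_tool is not None and mcp_tool in discovered_tools:
        return "mcp"
    raise LookupError(f"no advertised MCP tool for {action} on {resource}")
```

Raising on an unknown tool makes a removed or renamed tool visible instead of silently sending
the task to the wrong place.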

## Authentication Model

User OAuth is the primary documented path, and it is the expected auth model for the Zoom MCP
servers bundled with this plugin.
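
The sketch below shows where the user's access token goes on a Streamable HTTP request. It
assumes the server accepts a standard `Authorization: Bearer` header, as the MCP authorization
specification describes. The helper name is hypothetical, and token acquisition, session
initialization, and session headers are left out. The request is built but not sent.

```python
import json
import urllib.request
from typing import Any

ZOOM_MCP_URL = "https://mcp-us.zoom.us/mcp/zoom/streamable"


def build_mcp_request(
    access_token: str, request_id: int, method: str, params: dict[str, Any]
) -> urllib.request.Request:
    """Hypothetical helper: wrap one JSON-RPC call in an authenticated HTTP POST."""
    body = {"jsonrpc": "2.0", "id": request_id, "method": method, "params": params}
    return urllib.request.Request(
        ZOOM_MCP_URL,
        data=json.dumps(body).encode("utf-8"),
        headers={
            # Assumption: the user OAuth access token is sent as a bearer token.
            "Authorization": f"Bearer {access_token}",
            "Content-Type": "application/json",
            # Streamable HTTP servers may answer with JSON or with an event stream.
            "Accept": "application/json, text/event-stream",
        },
        method="POST",
    )
```

In practice an MCP client library usually manages these headers; the point is that the token
travels in a header on every request and never in the URL.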

## Protected Resource Metadata

The hosted MCP surfaces advertise supported scopes through OAuth protected-resource metadata.
Zoom MCP protected-resource metadata currently exposes:
- `ai_companion:read:search`
- `meeting:read:assets`
- `meeting:read:search`
- `cloud_recording:read:content`
- `cloud_recording:read:list_user_recordings`
- `docs:write:import`
- `docs:read:export`

Whiteboard MCP protected-resource metadata currently exposes:
- `whiteboard:write:whiteboard`
- `whiteboard:read:list_whiteboards`
- `whiteboard:read:whiteboard`
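
A client can compare the scopes it needs against both the advertised metadata and the token it
holds. This sketch assumes the metadata follows RFC 9728 (a `scopes_supported` array) and that
granted scopes arrive as the space-delimited `scope` string defined by OAuth 2.0. The helper name
and report keys are hypothetical, and fetching the metadata document is left to the caller.

```python
from typing import Any, Iterable


def check_scopes(
    required: Iterable[str], metadata: dict[str, Any], granted_scope: str
) -> dict[str, list[str]]:
    """Hypothetical helper: explain why a required scope is unavailable."""
    needed = set(required)
    # Assumption: RFC 9728 field name for advertised scopes.
    supported = set(metadata.get("scopes_supported", []))
    granted = set(granted_scope.split())
    return {
        # The surface does not advertise these scopes at all.
        "not_advertised": sorted(needed - supported),
        # The surface advertises these scopes, but the token lacks them.
        "not_granted": sorted((needed & supported) - granted),
    }


report = check_scopes(
    required=["meeting:read:search", "meeting:read:assets"],
    metadata={"scopes_supported": ["meeting:read:search", "meeting:read:assets"]},
    granted_scope="meeting:read:search",
)
```

The split matters for remediation: `not_granted` points to re-authorizing the user, while
`not_advertised` suggests the wrong surface (for example, a Whiteboard scope on Zoom MCP).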

## Retrieval Model

`search_meetings` is more than a title filter. It performs semantic retrieval over meeting
content, recap-linked assets, and recording-linked artifacts.

Two result families are especially useful:
- recap-oriented results with AI summaries and linked assets
- recording-oriented results for post-meeting content retrieval

When writing parsers, validate the live response shape from the server rather than relying on
older example field names.
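
A defensive parser might look like the sketch below. The `content`, `type`, `text`, and
`structuredContent` fields come from the MCP tool-result format. Whether Zoom fills
`structuredContent` or embeds JSON in a text item is an assumption, so both are tried. No Zoom
field names are hardcoded; the caller passes the names it observed in a live response. Both
helper names are hypothetical.

```python
import json
from typing import Any, Iterable


def extract_payload(result: dict[str, Any]) -> Any:
    """Return structured content if present, else the first text item that parses as JSON."""
    if result.get("structuredContent") is not None:
        return result["structuredContent"]
    # Assumption: the payload may be JSON serialized inside a text content item.
    for item in result.get("content", []):
        if item.get("type") != "text":
            continue
        try:
            return json.loads(item["text"])
        except json.JSONDecodeError:
            continue
    raise ValueError("tool result contains no JSON payload")


def require_fields(record: dict[str, Any], expected: Iterable[str]) -> dict[str, Any]:
    """Fail loudly, listing the observed keys, when the response shape has drifted."""
    missing = sorted(set(expected) - record.keys())
    if missing:
        raise ValueError(f"missing fields {missing}; observed {sorted(record)}")
    return record
```

Including the observed keys in the error message makes a renamed field quick to spot in logs.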

## Feature Prerequisites

AI Companion features such as **Smart Recording** and **Meeting Summary** must be enabled for
semantic retrieval and recap-linked content to be useful. They do not replace the required OAuth
scopes; a working setup needs both.
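
Because features and scopes are independent requirements, a preflight check can report them
separately. This is a sketch with a hypothetical helper: it assumes the caller already knows
which features are enabled (for example, from account settings) and which scopes the task needs.

```python
from typing import Iterable

# Feature names as written on this page, not API identifiers.
AI_COMPANION_FEATURES = ("Smart Recording", "Meeting Summary")


def preflight(
    enabled_features: Iterable[str],
    required_scopes: Iterable[str],
    granted_scopes: Iterable[str],
) -> list[str]:
    """Hypothetical helper: list every unmet prerequisite, features first."""
    # Assumption: feature state is supplied by the caller, not discovered here.
    enabled = set(enabled_features)
    problems = [f"feature disabled: {f}" for f in AI_COMPANION_FEATURES if f not in enabled]
    missing_scopes = sorted(set(required_scopes) - set(granted_scopes))
    problems += [f"scope missing: {s}" for s in missing_scopes]
    return problems
```

Enabling every feature still leaves scope problems in the list, and granting every scope still
leaves feature problems.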

## Error Layering

Failures can happen at two layers:
- MCP protocol layer (`-32001`, `-32602`, `-32603`)
- underlying Zoom API-style permission/resource failures surfaced through the MCP response

See [../references/error-codes.md](../references/error-codes.md).
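
A minimal sketch for telling protocol failures and tool execution failures apart: JSON-RPC puts
protocol failures in a top-level `error` member, and MCP marks tool execution failures with
`isError` inside `result`. The helper name and layer labels are hypothetical.

```python
from typing import Any


def classify_response(response: dict[str, Any]) -> tuple[str, str]:
    """Hypothetical helper: return (layer, detail) for a `tools/call` response."""
    error = response.get("error")
    if error is not None:
        # Protocol layer: codes such as -32001, -32602, -32603.
        return "protocol", f"{error['code']}: {error.get('message', '')}"

    result = response.get("result", {})
    if result.get("isError"):
        # Tool execution failure: collect any text content from the isError result.
        texts = [c["text"] for c in result.get("content", []) if c.get("type") == "text"]
        return "tool", " ".join(texts)

    return "ok", ""
```

Checking only for the top-level `error` member would treat a failed tool call as a success.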
