# OAuth Setup — Zoom MCP Server

## Overview

The documented path for Zoom MCP is a **General app** using **user-level OAuth**.
Each user authorizes with their own Zoom account, and the bundled connector defined in
[`.mcp.json`](../../../.mcp.json) sends the resulting bearer token to the MCP server.

## Step 1: Create a General App with User-Level OAuth

1. Go to [marketplace.zoom.us](https://marketplace.zoom.us) → **Develop** → **Build App**.
2. Create a **General app**.
3. Configure the app for **user-level OAuth**, which the per-user MCP path requires.
4. Set a redirect URL for your client or local test environment.
5. Note the client ID and client secret.

### If You Do Not Already Have a Redirect Endpoint

For development, there are three pragmatic options:

**Option 0: `localhost` and manually copy the code**

Example:

```text
http://localhost:3000/oauth/zoom/callback
```

If the local app does not actually handle the callback yet, the browser may show a failed page
load. You can still copy the `code` and `state` values from the browser URL and paste them into
Claude or your terminal flow so the token exchange can continue manually.

Pros:
- no tunnel and no third-party capture service
- fastest setup if you only need the authorization code once
- keeps the authorization code on your machine

Cons:
- manual copy/paste step every time
- no automatic code exchange or refresh flow
- less convenient if you repeat the auth flow often
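
The manual copy step can be scripted. This is a minimal sketch that pulls `code` and `state` out
of a pasted callback URL; the `query_param` helper and the sample values are hypothetical, and it
assumes the values need no percent-decoding.

```bash
# Hypothetical helper: print the value of one query parameter from a URL.
# Assumption: the value needs no percent-decoding.
query_param() {
  # Keep the text after "?", drop any "#fragment", put each pair on its own line,
  # then print the value whose key matches $2.
  printf '%s\n' "${1#*\?}" | cut -d'#' -f1 | tr '&' '\n' | sed -n "s/^$2=//p"
}

# Placeholder callback URL; single quotes keep the shell from interpreting "&".
callback='http://localhost:3000/oauth/zoom/callback?code=abc123&state=xyz789'
query_param "$callback" code    # prints abc123
query_param "$callback" state   # prints xyz789
```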

**Option 1: `ngrok` in front of a local callback server**

Example:

```text
Local app: http://localhost:3000/oauth/zoom/callback
Public redirect URL: https://your-subdomain.ngrok.app/oauth/zoom/callback
```

Pros:
- best match for the real OAuth flow because your own app receives the callback directly
- easy to inspect requests locally while keeping your app logic in one place
- useful if you also need to exchange the code for tokens automatically

Cons:
- requires running a local server plus the tunnel
- slightly more setup than a capture-only endpoint
- you are exposing a local service to the internet, so keep the callback narrow and temporary
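
A rough sketch of how the tunnel and the redirect URL fit together, assuming `ngrok` is installed
and authenticated and the callback server listens on port 3000. The `redirect_uri_for` helper is
hypothetical.

```bash
# In a separate terminal, forward a public URL to the local server
# (assumes ngrok is installed and authenticated):
#   ngrok http 3000

# Hypothetical helper: append the callback path to the tunnel's public base URL.
redirect_uri_for() {
  # Strip one trailing slash so the result has no double slash.
  printf '%s/oauth/zoom/callback\n' "${1%/}"
}

REDIRECT_URI=$(redirect_uri_for "https://your-subdomain.ngrok.app")
echo "$REDIRECT_URI"   # prints https://your-subdomain.ngrok.app/oauth/zoom/callback
```

If the tunnel hostname changes between sessions, update the redirect URL on the app to match.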

**Option 2: `webhook.site` for one-off callback capture**

Example:

```text
https://webhook.site/your-token
```

Pros:
- quick to set up when you just need to capture the authorization redirect once
- no local server required
- easy to inspect the query string and copy out `code` and `state`

Cons:
- not a full OAuth app backend; you still need to exchange the code for tokens yourself
- weaker fit for repeated development flows and team usage
- the authorization code is sensitive, so only use this for short-lived development testing and
  avoid shared or long-lived capture URLs

Practical recommendation:
- use plain `localhost` if you only need a one-off auth code and are fine copying it manually
- use `ngrok` if you are building a real integration or expect to repeat the flow
- use `webhook.site` only for quick one-off testing when you do not yet have a callback handler

## Step 2: Configure Zoom MCP Scopes

Add the MCP-specific granular scopes required by the tools you want to use.

| Product Area | Scope | Zoom label | Needed for |
|--------------|-------|------------|------------|
| AI Companion | `ai_companion:read:search` | Search across Zoom Meeting, Zoom Chat, and Zoom Doc, returning the most relevant results based on the query. | semantic MCP search |
| Meeting | `meeting:read:search` | Search and view meetings | `search_meetings` |
| Meeting | `meeting:read:assets` | View a meeting's assets | `get_meeting_assets` |
| Recording | `cloud_recording:read:list_user_recordings` | Lists all cloud recordings for a user. | `recordings_list` |
| Recording | `cloud_recording:read:content` | read recording content scope | `get_recording_resource` |
| Zoom Docs | `docs:write:import` | Create new file by import | `create_file_with_content` |
| Zoom Docs | `docs:read:export` | Read file content in Markdown format | `get_file_content` |

Minimum recommendation for the main Zoom MCP connector:
- use a General app
- use user-level OAuth
- include all seven scopes from the table above on the same app

For the dedicated Zoom Docs MCP connector:
- add `docs:write:import` if you want Docs creation
- add `docs:read:export` if you want Docs retrieval
- export the resulting token as `ZOOM_DOCS_MCP_ACCESS_TOKEN`
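
Once you have a token, it can help to compare the granted scopes with the table above. This
sketch assumes the token response reports granted scopes as a space-separated `scope` string, as
in standard OAuth 2.0; the `missing_scopes` helper and the sample value are hypothetical.

```bash
# The seven scopes listed in the table.
REQUIRED_SCOPES="ai_companion:read:search meeting:read:search meeting:read:assets
cloud_recording:read:list_user_recordings cloud_recording:read:content
docs:write:import docs:read:export"

# Hypothetical helper: print each required scope that is absent from $1.
# Assumption: $1 is a single-line, space-separated scope string.
missing_scopes() {
  for scope in $REQUIRED_SCOPES; do
    # Pad with spaces so only whole scope names match.
    case " $1 " in
      *" $scope "*) ;;
      *) echo "$scope" ;;
    esac
  done
}

# Placeholder value with the two Docs scopes left out.
granted="ai_companion:read:search meeting:read:search meeting:read:assets cloud_recording:read:list_user_recordings cloud_recording:read:content"
missing_scopes "$granted"   # prints docs:write:import and docs:read:export, one per line
```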

Whiteboard MCP uses a separate scope set. See [../whiteboard/SKILL.md](../whiteboard/SKILL.md).

## Step 3: Authorize and Exchange for Tokens

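1. Construct the authorization URL. URL-encode the redirect URL from Step 1, and set `state` to a
   random value that you generate for this request:
   ```text
   https://zoom.us/oauth/authorize?response_type=code&client_id=YOUR_CLIENT_ID&redirect_uri=YOUR_REDIRECT_URI&state=YOUR_STATE
   ```
2. Sign in as the Zoom user who should authorize the app and approve the requested scopes.
3. Confirm that the `state` in the redirect URL matches the value you sent, then copy the `code`.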
4. Exchange the code for tokens:
   ```bash
   curl -X POST https://zoom.us/oauth/token \
     -u "CLIENT_ID:CLIENT_SECRET" \
     -d "grant_type=authorization_code&code=CODE&redirect_uri=REDIRECT_URI"
   ```
5. Store the returned `access_token` and `refresh_token`.
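
Building the authorization URL by hand makes it easy to miss the encoding. A minimal sketch that
encodes the parameters and attaches a random `state` (the standard OAuth guard against forged
callbacks); `urlencode` and `authorize_url` are hypothetical helpers, and ASCII input is assumed.

```bash
# Hypothetical helper: percent-encode everything except unreserved characters.
# Assumption: the input is ASCII.
urlencode() {
  s=$1
  while [ -n "$s" ]; do
    rest=${s#?}        # everything after the first character
    c=${s%"$rest"}     # the first character
    s=$rest
    case $c in
      [A-Za-z0-9._~-]) printf '%s' "$c" ;;
      *) printf '%%%02X' "'$c" ;;   # a leading quote makes printf use the character code
    esac
  done
}

# Hypothetical helper. Arguments: client ID, redirect URL, state.
authorize_url() {
  printf 'https://zoom.us/oauth/authorize?response_type=code&client_id=%s&redirect_uri=%s&state=%s\n' \
    "$(urlencode "$1")" "$(urlencode "$2")" "$(urlencode "$3")"
}

# 16 random bytes as 32 hex characters; keep this value to compare with the callback.
STATE=$(od -An -N16 -tx1 /dev/urandom | tr -d ' \n')
authorize_url "YOUR_CLIENT_ID" "http://localhost:3000/oauth/zoom/callback" "$STATE"
```

Discard the `code` if the callback's `state` differs from `$STATE`.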

Treat the refresh token as **single-use**:
- any successful refresh can return a new refresh token
- persist the newly returned refresh token atomically with the new access token
- stop using the old refresh token after a successful refresh
- avoid concurrent refresh requests against the same stored token
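
One way to meet the atomic-write and no-concurrency rules with file-based storage is a
write-then-rename plus a directory lock. This is a sketch only: the `TOKEN_FILE` location and the
`save_tokens` and `with_refresh_lock` helpers are hypothetical.

```bash
# Assumption: tokens live in a local file at this hypothetical path.
TOKEN_FILE="${TOKEN_FILE:-$HOME/.zoom-mcp-tokens}"

# Hypothetical helper. Arguments: access token, refresh token.
# Writes both to a temp file in the same directory, then renames it over the old file,
# so readers see either the old pair or the new pair.
save_tokens() {
  tmp=$(mktemp "$TOKEN_FILE.XXXXXX") || return 1
  printf 'ZOOM_MCP_ACCESS_TOKEN=%s\nZOOM_REFRESH_TOKEN=%s\n' "$1" "$2" > "$tmp" &&
    mv "$tmp" "$TOKEN_FILE"
}

# Hypothetical helper: run a command only if no other caller holds the lock.
# mkdir fails when the directory already exists, so only one caller can win.
with_refresh_lock() {
  if ! mkdir "$TOKEN_FILE.lock" 2>/dev/null; then
    echo "refresh already in progress" >&2
    return 1
  fi
  rc=0
  "$@" || rc=$?
  rmdir "$TOKEN_FILE.lock"
  return "$rc"
}
```

Run the whole refresh (read the stored token, call the token endpoint, save the result) inside
`with_refresh_lock`. If a process is killed while holding the lock, remove the `.lock` directory
by hand.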

If you used `webhook.site`, the callback will arrive as a captured request and the `code`
parameter will be in the query string. Exchange it immediately and do not keep using the same
capture URL longer than necessary.

## Step 4: Enable AI Companion Features

Smart Recording and Meeting Summary are feature prerequisites for useful semantic meeting
search, meeting assets, and transcript-rich recording content.

In the Zoom web portal:
1. Go to **Admin → Account Management → Account Settings → AI Companion**.
2. Enable **Smart Recording**.
3. Enable **Meeting Summary**.

Important:
- these settings do **not** replace the OAuth scopes above
- they affect whether useful recap and transcript content exists for MCP retrieval

## Step 5: Provide the Token to the Bundled MCP Connector

Export the token environment variables used by this plugin:

```bash
export ZOOM_MCP_ACCESS_TOKEN="YOUR_ACCESS_TOKEN"
export ZOOM_DOCS_MCP_ACCESS_TOKEN="YOUR_DOCS_ACCESS_TOKEN"
```

Verification:
- restart Claude Code or re-enable the plugin so the bundled MCP server restarts with the token
- confirm the client can see `recordings_list`, `search_meetings`, `get_meeting_assets`,
  and `get_recording_resource`
- for the dedicated Docs server, confirm the client can see `create_file_with_content`
  and `get_file_content`
- if your client exposes protocol inspection, use `tools/list` as the authority for the live catalog
- run a simple tool such as `recordings_list` to verify the token has the correct MCP scopes
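
If you can copy a `tools/list` response out of your client, a quick check like the sketch below
shows which expected tools are absent. The `missing_tools` helper and the trimmed sample response
are hypothetical, and the text match on `"name"` fields is a shortcut rather than full JSON parsing.

```bash
# Hypothetical helper. Arguments: tools/list response text, then expected tool names.
# Prints each tool name that has no matching "name" field in the response.
missing_tools() {
  response=$1
  shift
  for tool in "$@"; do
    printf '%s\n' "$response" |
      grep -Eq "\"name\"[[:space:]]*:[[:space:]]*\"$tool\"" || echo "$tool"
  done
}

# Made-up, trimmed response that lists only two tools.
sample='{"jsonrpc":"2.0","id":1,"result":{"tools":[{"name":"recordings_list"},{"name":"search_meetings"}]}}'
missing_tools "$sample" recordings_list search_meetings get_meeting_assets get_recording_resource
# prints get_meeting_assets and get_recording_resource, one per line
```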

## Token Lifecycle

| Property | Details |
|----------|---------|
| Access token expiry | About 1 hour |
| Refresh flow | Exchange `refresh_token` for a new `access_token` and replacement `refresh_token` |
| Client update | Update `ZOOM_MCP_ACCESS_TOKEN` (and `ZOOM_DOCS_MCP_ACCESS_TOKEN` if you use the Docs connector), then restart Claude Code or re-enable the plugin |
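
Because access tokens last about an hour, it is reasonable to refresh slightly early. A small
sketch, assuming you record the issue time and a lifetime in seconds (such as the OAuth
`expires_in` value); the `needs_refresh` helper and the 300-second margin are illustrative choices.

```bash
# Hypothetical helper. Arguments: issue time (epoch seconds), lifetime (seconds),
# and an optional current time. Succeeds when the token is within 300 seconds of
# expiry or already expired; the margin is an assumption.
needs_refresh() {
  now=${3:-$(date +%s)}
  [ "$now" -ge $(( $1 + $2 - 300 )) ]
}

issued_at=$(date +%s)
if needs_refresh "$issued_at" 3600; then
  echo "refresh now"
else
  echo "token still fresh"   # this branch runs for a token issued just now
fi
```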

Refresh exchange:

```bash
curl -X POST https://zoom.us/oauth/token \
  -u "CLIENT_ID:CLIENT_SECRET" \
  -d "grant_type=refresh_token&refresh_token=YOUR_REFRESH_TOKEN"
```

After a successful refresh:
- replace the stored access token
- replace the stored refresh token
- treat the previously used refresh token as spent
- restart Claude Code or re-enable the plugin if you are injecting tokens through env vars
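
These steps might look like the following when tokens are injected through env vars. The
`json_field`, `apply_refresh`, and `refresh_tokens` helpers are hypothetical, and the `sed`
extraction assumes a flat JSON response with no escaped quotes; a real JSON parser is safer.

```bash
# Hypothetical helper: print a string field from flat JSON.
# Assumption: values contain no escaped quotes.
json_field() {
  printf '%s\n' "$1" | sed -n "s/.*\"$2\"[[:space:]]*:[[:space:]]*\"\([^\"]*\)\".*/\1/p"
}

# Hypothetical helper: replace both tokens, or neither if the response lacks one.
apply_refresh() {
  access=$(json_field "$1" access_token)
  refresh=$(json_field "$1" refresh_token)
  if [ -z "$access" ] || [ -z "$refresh" ]; then
    return 1
  fi
  export ZOOM_MCP_ACCESS_TOKEN="$access" ZOOM_REFRESH_TOKEN="$refresh"
}

# Hypothetical helper: call the token endpoint and apply the result.
refresh_tokens() {
  response=$(curl -sS -X POST https://zoom.us/oauth/token \
    -u "$ZOOM_CLIENT_ID:$ZOOM_CLIENT_SECRET" \
    -d "grant_type=refresh_token" \
    --data-urlencode "refresh_token=$ZOOM_REFRESH_TOKEN") || return 1
  apply_refresh "$response"
}
```

`export` only affects the current shell and processes started from it, so relaunch Claude Code
from that shell and persist the new refresh token elsewhere before closing it.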

## Environment Variables

```bash
ZOOM_CLIENT_ID=your_client_id
ZOOM_CLIENT_SECRET=your_client_secret
ZOOM_MCP_ACCESS_TOKEN=your_access_token
ZOOM_DOCS_MCP_ACCESS_TOKEN=your_docs_access_token
ZOOM_REFRESH_TOKEN=your_refresh_token
```
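
Plain `NAME=value` lines are not inherited by child processes unless they are exported. Assuming
you keep them in a local file outside version control, a sketch like this loads and checks them;
the helper names and the `./zoom.env` path are hypothetical.

```bash
# Hypothetical helper: source a NAME=value file and export every assignment.
# Pass a path that contains a slash, such as ./zoom.env (hypothetical name).
load_zoom_env() {
  [ -r "$1" ] || return 1
  set -a   # mark every variable assigned from here on for export
  . "$1"
  set +a
}

# Hypothetical helper: print each variable that is unset or empty in the environment.
missing_zoom_vars() {
  for name in ZOOM_CLIENT_ID ZOOM_CLIENT_SECRET ZOOM_MCP_ACCESS_TOKEN \
    ZOOM_DOCS_MCP_ACCESS_TOKEN ZOOM_REFRESH_TOKEN; do
    [ -n "$(printenv "$name")" ] || echo "$name"
  done
}
```

For example, run `load_zoom_env ./zoom.env && missing_zoom_vars` before starting Claude Code; no
output means all five variables are set.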

See also: [../../oauth/SKILL.md](../../oauth/SKILL.md)
