# Create a Zoom Doc

Use the dedicated `zoom-docs-mcp` server for Zoom Docs creation and retrieval.
The officially documented Docs tools are `create_file_with_content` and `get_file_content`.

## Required Scope

- `docs:write:import`
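
A client can check for this scope before calling the tool. This is a minimal sketch, assuming the granted scopes are available as a space-delimited string (the OAuth 2.0 convention); `can_create_docs` and `example:read` are hypothetical names.

```python
REQUIRED_SCOPE = "docs:write:import"


def can_create_docs(granted_scopes: str) -> bool:
    """Hypothetical helper: report whether the Docs creation scope was granted."""
    # Assumption: scopes arrive as one space-delimited string.
    # Splitting first compares whole scope names rather than substrings.
    return REQUIRED_SCOPE in granted_scopes.split()


# "example:read" is a made-up scope used only for illustration.
print(can_create_docs("example:read docs:write:import"))  # True
print(can_create_docs("example:read"))  # False
```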

## Basic Flow

### Step 1: Gather the source content

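If the source is meeting content, retrieve it first with the current Zoom MCP retrieval tools: find the meeting with `search_meetings`, then fetch its assets with `get_meeting_assets`.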

```text
search_meetings
  q: "Q1 planning"
  from: "2026-03-01"
  to: "2026-03-06"
```

```text
get_meeting_assets
  meetingId: "MEETING_ID_OR_UUID"
```

### Step 2: Create the Zoom Doc

```text
create_file_with_content
  file_name: "Q1 Planning — Action Items"
  content: "# Action Items\n\n- Owner: ..."
```

Optional parameter:
- `parent_id` to place the document under a specific folder or parent object
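
MCP clients send a tool invocation as a JSON-RPC `tools/call` request. This minimal sketch renders action items as Markdown and builds such a request, including `parent_id` only when it is given; `build_create_doc_request`, its parameters, and the sample item are hypothetical, and most MCP clients assemble this envelope for you.

```python
import json
from typing import Any, Optional


def build_create_doc_request(
    file_name: str,
    items: list[str],
    parent_id: Optional[str] = None,
    request_id: int = 1,
) -> dict[str, Any]:
    """Hypothetical helper: build a tools/call request for create_file_with_content."""
    # Render the items as a Markdown heading followed by a bullet list.
    content = "# Action Items\n\n" + "\n".join(f"- {item}" for item in items)
    arguments = {"file_name": file_name, "content": content}
    # Omit parent_id entirely when unset instead of sending null.
    if parent_id is not None:
        arguments["parent_id"] = parent_id
    return {
        "jsonrpc": "2.0",
        "id": request_id,
        "method": "tools/call",
        "params": {"name": "create_file_with_content", "arguments": arguments},
    }


# The item text is made-up sample data.
request = build_create_doc_request("Q1 Planning Action Items", ["Draft the budget"])
print(json.dumps(request, indent=2))
```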

## Verified Result Shape

Successful calls return:
- `file_id`
- `file_link`

MCP clients may not surface both fields: expect at least the created file ID and, in practice, often a direct Docs link.
Always parse the actual response from the MCP client rather than assuming both fields are present.
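
One defensive approach treats `file_id` as required and `file_link` as optional. This is a minimal sketch that takes the fields you have already parsed from the MCP client's response, and `parse_created_doc` is a hypothetical helper.

```python
from typing import Any, Optional


def parse_created_doc(payload: dict[str, Any]) -> tuple[str, Optional[str]]:
    """Hypothetical helper: return (file_id, file_link or None)."""
    file_id = payload.get("file_id")
    if not file_id:
        raise ValueError("tool result has no file_id")
    # The link may be absent, so callers receive None in that case.
    return file_id, payload.get("file_link")


# Made-up sample that carries only the file ID.
sample = {"file_id": "FILE_ID"}
print(parse_created_doc(sample))  # ('FILE_ID', None)
```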

## Example Prompts

- "Create a Zoom Doc with the action items from today's planning meeting."
- "Search for the product review and publish the recap as a Zoom Doc."
- "Turn these Markdown notes into a Zoom Doc."
