# Meeting Lifecycle: Use REST for CRUD

The current Zoom MCP surface does **not** expose deterministic tools for
creating, updating, listing, or deleting meetings.

If the user needs meeting lifecycle management, route to the REST API skill:
- [../../rest-api/SKILL.md](../../rest-api/SKILL.md)

## What Zoom MCP Is Good For

Use Zoom MCP for:
- semantic search across meetings
- retrieval of meeting-linked assets
- recording-resource retrieval
- Zoom Docs creation from Markdown

## What To Use Instead for CRUD

Use the REST API to:
- create a meeting
- reschedule or update a meeting
- list scheduled meetings deterministically
- delete a meeting or a single occurrence of a recurring meeting
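
A minimal sketch of how these four operations can map to HTTP requests, assuming the Zoom
REST API v2 base URL, its meeting endpoints, and an OAuth access token with suitable scopes.
The helper names are hypothetical; confirm paths and parameters against the REST API skill.

```python
import json
import urllib.parse
import urllib.request

# Assumption: Zoom REST API v2 base URL.
BASE_URL = "https://api.zoom.us/v2"


def build_request(method, path, token, query=None, body=None):
    """Hypothetical helper: build an authenticated request without sending it."""
    url = BASE_URL + path
    if query:
        url += "?" + urllib.parse.urlencode(query)
    headers = {"Authorization": f"Bearer {token}"}
    data = None
    if body is not None:
        headers["Content-Type"] = "application/json"
        data = json.dumps(body).encode("utf-8")
    return urllib.request.Request(url, data=data, headers=headers, method=method)


# The paths and query parameters below are assumptions to verify against the API reference.
def create_meeting(token, body, user_id="me"):
    return build_request("POST", f"/users/{user_id}/meetings", token, body=body)


def update_meeting(token, meeting_id, changes):
    # PATCH carries only the fields being changed.
    return build_request("PATCH", f"/meetings/{meeting_id}", token, body=changes)


def list_meetings(token, user_id="me"):
    query = {"type": "scheduled"}
    return build_request("GET", f"/users/{user_id}/meetings", token, query=query)


def delete_meeting(token, meeting_id, occurrence_id=None):
    # An occurrence_id narrows the delete to one occurrence of a recurring meeting.
    query = {"occurrence_id": occurrence_id} if occurrence_id else None
    return build_request("DELETE", f"/meetings/{meeting_id}", token, query=query)
```

Each function returns an unsent request, which leaves room to confirm a destructive action
with the user before passing it to `urllib.request.urlopen`.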

## Hybrid Pattern

Start with MCP when the user asks about meeting content or wants a recap. Hand off to REST
only when the next action is a deterministic create, update, list, or delete step.

Example:

```text
1. search_meetings
   q: "client onboarding"
   from: "2026-03-01"
   to: "2026-03-06"

2. get_meeting_assets
   meetingId: "MEETING_ID_OR_UUID"

3. If the user then wants to reschedule or delete the meeting,
   route to zoom-rest-api and perform the CRUD operation there.
```
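
The three steps above can be sketched as MCP `tools/call` messages plus a routing check. The
tool names and arguments come from the example; the intent labels and helper functions are
hypothetical, and sending the messages is left to the MCP client.

```python
import itertools
import json

# Hypothetical intent labels, grouped by the surface that should handle them.
MCP_INTENTS = {"search", "recap", "assets", "recording", "create_doc"}
REST_INTENTS = {"create", "update", "list", "delete"}

_request_ids = itertools.count(1)


def route(intent):
    """Hypothetical helper: return the skill that should handle an intent."""
    if intent in REST_INTENTS:
        return "zoom-rest-api"
    if intent in MCP_INTENTS:
        return "zoom-mcp"
    raise ValueError(f"unknown intent: {intent}")


def tool_call(name, arguments):
    """Hypothetical helper: wrap a tool invocation in a JSON-RPC 2.0 envelope."""
    return {
        "jsonrpc": "2.0",
        "id": next(_request_ids),
        "method": "tools/call",
        "params": {"name": name, "arguments": arguments},
    }


# Steps 1 and 2 stay on MCP.
search = tool_call(
    "search_meetings",
    {"q": "client onboarding", "from": "2026-03-01", "to": "2026-03-06"},
)
assets = tool_call("get_meeting_assets", {"meetingId": "MEETING_ID_OR_UUID"})
print(json.dumps([search, assets], indent=2))

# Step 3: a reschedule is an update, so it leaves MCP.
print(route("update"))  # prints "zoom-rest-api"
```

Raising on an unknown intent, rather than defaulting to one surface, keeps an ambiguous
request from turning into an unintended change. Check which identifier the REST endpoint
expects at handoff, since step 2 accepts either a meeting ID or a UUID.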

## Example Prompts That Should Route to REST

- "Create a 45-minute design review for next Tuesday."
- "Move my Q1 planning meeting to Friday at 3pm Pacific."
- "Delete the team sync meeting scheduled for March 10th."
- "Show me all my scheduled meetings for this week."
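
The first two prompts need relative dates resolved before any REST call. A minimal sketch,
assuming the Zoom meeting fields `topic`, `type`, `start_time`, `duration`, and `timezone`,
and reading "next Tuesday" as the first Tuesday after today. The reference date, the 10:00
start time, the time zone of the first meeting, and the helper names are hypothetical.

```python
from datetime import date, datetime, time, timedelta

TUESDAY, FRIDAY = 1, 4  # date.weekday() numbering, where Monday is 0


def next_weekday(today, weekday):
    """Hypothetical helper: first date strictly after today on the given weekday."""
    days_ahead = (weekday - today.weekday() - 1) % 7 + 1
    return today + timedelta(days=days_ahead)


def local_start(day, hour):
    """Hypothetical helper: local timestamp with no offset, paired with a timezone field."""
    return datetime.combine(day, time(hour)).isoformat()


today = date(2026, 3, 4)  # hypothetical reference date (a Wednesday)

# "Create a 45-minute design review for next Tuesday."
create_body = {
    "topic": "Design review",
    "type": 2,  # assumption: 2 denotes a scheduled meeting
    "start_time": local_start(next_weekday(today, TUESDAY), 10),  # 10:00 is assumed
    "duration": 45,  # minutes
    "timezone": "America/Los_Angeles",  # assumed; the prompt names no zone
}

# "Move my Q1 planning meeting to Friday at 3pm Pacific."
update_body = {
    "start_time": local_start(next_weekday(today, FRIDAY), 15),
    "timezone": "America/Los_Angeles",
}

print(create_body["start_time"])  # prints 2026-03-10T10:00:00
print(update_body["start_time"])  # prints 2026-03-06T15:00:00
```

In practice, ask the user for a missing start time instead of assuming one. The move and
delete prompts name a meeting by title, so its ID has to be looked up before the change.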
