# Search and Act — Zoom MCP Patterns

Patterns for finding meetings and taking action using the current Zoom MCP tool surface.

## Search by Topic or Time Range

```text
search_meetings
  q: "budget review"
  from: "2026-03-01"
  to: "2026-03-06"
  page_size: 10
```

Use this when the user describes what was discussed, or roughly when, but does not have a meeting ID.
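
As a rough picture of what this call looks like on the wire, the sketch below wraps the same
arguments in an MCP `tools/call` JSON-RPC request. The tool name and argument names come from
the example above; `build_search_request` and its date-range check are hypothetical additions.

```python
import json
from datetime import date


def build_search_request(q: str, start: date, end: date, page_size: int = 10, request_id: int = 1) -> dict:
    """Hypothetical helper: wrap search_meetings arguments in an MCP tools/call request."""
    # Illustrative guard: reject an inverted range before sending anything.
    if start > end:
        raise ValueError("'from' must not be later than 'to'")
    return {
        "jsonrpc": "2.0",
        "id": request_id,
        "method": "tools/call",
        "params": {
            "name": "search_meetings",
            "arguments": {
                "q": q,
                # isoformat() yields YYYY-MM-DD, matching the example above.
                "from": start.isoformat(),
                "to": end.isoformat(),
                "page_size": page_size,
            },
        },
    }


request = build_search_request("budget review", date(2026, 3, 1), date(2026, 3, 6))
print(json.dumps(request, indent=2))
```

An MCP client normally builds this envelope for you; the part worth checking is the `arguments`
object.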

## Search Then Inspect Assets

```text
Step 1:
search_meetings
  q: "product roadmap"
  from: "2026-03-01"
  to: "2026-03-06"

Step 2:
get_meeting_assets
  meetingId: "MEETING_ID_OR_UUID"
```

Pass the ID or UUID of the meeting found in Step 1 as `meetingId` in Step 2. This is the main
MCP pattern for retrieving summaries, recording references, linked docs, and other meeting assets.

## Search Then Inspect Recording Resources

```text
Step 1:
search_meetings
  q: "all hands"
  from: "2026-03-01"
  to: "2026-03-06"

Step 2:
get_recording_resource
  meetingId: "MEETING_ID_OR_UUID"
```

Use this when the user needs transcript or playback resources for a meeting that has already
been identified.

## Search Then Create a Zoom Doc

```text
Step 1:
search_meetings
  q: "Q1 planning"

Step 2:
get_meeting_assets
  meetingId: "MEETING_ID_OR_UUID"

Step 3:
switch to the dedicated zoom-docs-mcp server

Step 4:
create_file_with_content
  file_name: "Q1 Planning Summary"
  content: "# Decisions\n\n- ..."
```
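
Step 3 matters because the read calls and the write call go to different servers. The sketch
below models that with two separate callables. `zoom_mcp`, `zoom_docs_mcp`, `choose_meeting_id`,
`render_markdown`, and `recap_to_doc` are hypothetical names; the tool and argument names come
from the steps above.

```python
from typing import Any, Callable

# Hypothetical client interface: (tool name, arguments) -> parsed result.
ToolCaller = Callable[[str, dict[str, Any]], dict[str, Any]]


def recap_to_doc(
    zoom_mcp: ToolCaller,
    zoom_docs_mcp: ToolCaller,
    choose_meeting_id: Callable[[dict[str, Any]], str],
    render_markdown: Callable[[dict[str, Any]], str],
    q: str,
    file_name: str,
) -> dict[str, Any]:
    """Hypothetical helper: read from one server, write the doc through the other."""
    # Steps 1 and 2 run against the Zoom MCP server.
    results = zoom_mcp("search_meetings", {"q": q})
    assets = zoom_mcp("get_meeting_assets", {"meetingId": choose_meeting_id(results)})
    # Steps 3 and 4 run against the zoom-docs-mcp server.
    return zoom_docs_mcp(
        "create_file_with_content",
        {"file_name": file_name, "content": render_markdown(assets)},
    )


def fake_zoom_mcp(name: str, args: dict[str, Any]) -> dict[str, Any]:
    """Stub with placeholder data for the two read calls."""
    if name == "search_meetings":
        return {"placeholder_ids": ["MEETING_ID_OR_UUID"]}
    return {"placeholder_items": ["Decision A", "Decision B"]}


def fake_render(assets: dict[str, Any]) -> str:
    """Stub renderer: format the placeholder items as a Markdown list."""
    bullets = "\n".join(f"- {item}" for item in assets["placeholder_items"])
    return f"# Decisions\n\n{bullets}"


doc = recap_to_doc(
    fake_zoom_mcp,
    lambda name, args: {"tool": name, **args},  # stub that echoes the write call
    lambda results: results["placeholder_ids"][0],  # stub that takes the first placeholder ID
    fake_render,
    "Q1 planning",
    "Q1 Planning Summary",
)
print(doc)
```

Passing the renderer in keeps the flow independent of the exact asset payload.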

## When to Hand Off to REST

Do not assume the current Zoom MCP surface exposes meeting CRUD. Route to
[../../rest-api/SKILL.md](../../rest-api/SKILL.md) when the user asks for a deterministic
operation such as:

- create a meeting
- reschedule a meeting
- update meeting settings
- delete a meeting
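
The routing rule can be sketched as a lookup from an already classified intent to a destination.
The intent labels, destination strings, and `route` function are hypothetical; only the split
between Zoom MCP, `zoom-docs-mcp`, and REST comes from this page.

```python
# Hypothetical intent labels mapped to hypothetical destination names.
ROUTES = {
    "search_meetings": "zoom-mcp",
    "inspect_assets": "zoom-mcp",
    "inspect_recordings": "zoom-mcp",
    "create_doc": "zoom-docs-mcp",
    "create_meeting": "rest-api",
    "reschedule_meeting": "rest-api",
    "update_meeting_settings": "rest-api",
    "delete_meeting": "rest-api",
}


def route(intent: str) -> str:
    """Hypothetical helper: return the destination for a classified intent."""
    try:
        return ROUTES[intent]
    except KeyError:
        # Fail loudly rather than defaulting to an MCP tool that may not exist.
        raise ValueError(f"unrouted intent: {intent}") from None


print(route("reschedule_meeting"))  # rest-api
```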

## Example Prompts

- "Find meetings about the product launch in February and summarize them."
- "Look up last week's all-hands and pull the recording resources."
- "Search for Q1 planning discussions and create a Zoom Doc from the recap."
- "I need to reschedule a meeting" → hand off to the REST API skill.
