# Transcript and Summary Retrieval

Use the Zoom MCP server to search meeting content, retrieve assets linked to a meeting, or
fetch recording resources after a meeting ends.

## Path 1: Semantic Search and Meeting Assets

Use this path when the user identifies a meeting by what was discussed, a topic, or a time range.

### Prerequisites

- `meeting:read:search` scope (required by `search_meetings`)
- `meeting:read:assets` scope (required by `get_meeting_assets`)
- AI Companion features such as **Smart Recording** and **Meeting Summary** enabled, so that useful recap data is available

### Step 1: Search meetings

```text
search_meetings
  q: "Q4 budget discussion"
  from: "2026-03-01"
  to: "2026-03-06"
  page_size: 20
```
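
An MCP client sends a tool invocation like this one as a JSON-RPC `tools/call` request. The
following is a minimal sketch of that envelope, using only the arguments listed for
`search_meetings`. The `build_search_call` helper and the fixed request `id` are hypothetical,
and transport and authentication are left out.

```python
import json
from datetime import date


def build_search_call(query: str, start: date, end: date, page_size: int = 20) -> dict:
    """Hypothetical helper: wrap search_meetings arguments in a tools/call request."""
    if start > end:
        raise ValueError("start must not be after end")
    return {
        "jsonrpc": "2.0",
        "id": 1,  # Illustrative only; a real client uses a unique id per request.
        "method": "tools/call",
        "params": {
            "name": "search_meetings",
            "arguments": {
                "q": query,
                "from": start.isoformat(),  # Formats as YYYY-MM-DD.
                "to": end.isoformat(),
                "page_size": page_size,
            },
        },
    }


request = build_search_call("Q4 budget discussion", date(2026, 3, 1), date(2026, 3, 6))
print(json.dumps(request, indent=2))
```

Taking `date` objects instead of strings catches malformed dates before the request is built.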

### Step 2: Choose a meeting and retrieve assets

```text
get_meeting_assets
  meetingId: "MEETING_ID_OR_UUID"
```

The result is a bundle of assets linked to the meeting, which can include:
- AI summary or recap-linked content
- recording references
- linked documents
- whiteboard links

Do not hardcode field names until you have confirmed them against a current live response.
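
One way to check a live response is to list every key path it contains. This is a small sketch,
assuming the response has already been decoded from JSON. The `key_paths` helper and all
`example_*` fields are hypothetical and do not reflect the real response schema.

```python
from typing import Any


def key_paths(value: Any, prefix: str = "") -> set[str]:
    """Hypothetical helper: collect dotted key paths, marking list nesting with []."""
    paths: set[str] = set()
    if isinstance(value, dict):
        for key, child in value.items():
            path = f"{prefix}.{key}" if prefix else key
            paths.add(path)
            paths |= key_paths(child, path)
    elif isinstance(value, list):
        # Merge the paths of all items, since items may have different keys.
        for child in value:
            paths |= key_paths(child, f"{prefix}[]")
    return paths


# Made-up payload; substitute a decoded get_meeting_assets response.
sample = {
    "example_summary": {"text": "placeholder"},
    "example_docs": [{"url": "https://example.com/doc"}],
}
for path in sorted(key_paths(sample)):
    print(path)
```

The output lists only field names, not values, which keeps meeting content out of logs.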

## Path 2: Recording-Oriented Retrieval

Use this path when the user needs transcripts, playback resources, or a list of recordings
for a given user and date range.

### Prerequisites

- `cloud_recording:read:list_user_recordings` scope (required by `recordings_list`)
- `cloud_recording:read:content` scope (required by `get_recording_resource`)

### Step 1: List recordings

```text
recordings_list
  userId: "me"
  from: "2026-03-01"
  to: "2026-03-06"
  page_size: 50
```
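
Requests such as "my recordings from the last six days" need to be turned into explicit `from`
and `to` dates. A minimal sketch follows. The `recordings_args` helper and its `days` and `today`
parameters are hypothetical.

```python
from datetime import date, timedelta


def recordings_args(days: int, today: date, user_id: str = "me", page_size: int = 50) -> dict:
    """Hypothetical helper: build recordings_list arguments for the last `days` days."""
    if days < 1:
        raise ValueError("days must be at least 1")
    # This helper counts today as one of the days.
    start = today - timedelta(days=days - 1)
    return {
        "userId": user_id,
        "from": start.isoformat(),
        "to": today.isoformat(),
        "page_size": page_size,
    }


args = recordings_args(days=6, today=date(2026, 3, 6))
print(args["from"], args["to"])  # 2026-03-01 2026-03-06
```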

### Step 2: Retrieve recording resources

```text
get_recording_resource
  meetingId: "MEETING_UUID_OR_RECORDING_ID"
```

Use this tool when the user needs recording data such as:
- transcript timelines
- summary segments
- next-step segments
- playback URLs
- recording metadata
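
While exploring a live response, the top-level fields can be sorted roughly into these
categories by keyword. This is only a heuristic sketch: `categorize`, the keyword hints, and the
`example_*` field names are assumptions, not the real `get_recording_resource` schema.

```python
# Assumed keyword hints; adjust them after inspecting a live response.
CATEGORY_HINTS = {
    "transcript": ("transcript", "timeline"),
    "summary": ("summary",),
    "next_steps": ("next_step", "nextstep"),
    "playback": ("playback", "play_url"),
}


def categorize(resource: dict) -> dict[str, dict]:
    """Hypothetical helper: group top-level fields by the first matching category."""
    grouped: dict[str, dict] = {name: {} for name in (*CATEGORY_HINTS, "metadata")}
    for key, value in resource.items():
        lowered = key.lower()
        category = next(
            (name for name, hints in CATEGORY_HINTS.items()
             if any(hint in lowered for hint in hints)),
            "metadata",  # Fields that match no hint are treated as metadata.
        )
        grouped[category][key] = value
    return grouped


# Made-up payload for illustration.
groups = categorize({
    "example_timeline": [],
    "example_next_steps": [],
    "example_duration": 30,
})
print({name: list(fields) for name, fields in groups.items()})
```

Once the real field names are confirmed, explicit lookups are safer than keyword matching.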

## Choosing Between the Paths

| Need | Preferred path |
|------|----------------|
| Search by topic or what was discussed | `search_meetings` → `get_meeting_assets` |
| Inspect all meeting-linked assets | `get_meeting_assets` |
| List recordings by user/date | `recordings_list` |
| Fetch recording-oriented resources for a specific meeting | `get_recording_resource` |
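
The table can be sketched as a small routing function. The `choose_tools` helper and its flags
are hypothetical, and checking for a known meeting first is an assumption made here because a
known meeting does not need to be searched for.

```python
def choose_tools(has_meeting: bool, has_topic: bool, wants_recording: bool) -> list[str]:
    """Hypothetical helper: return the tools to call, in order."""
    if has_meeting:
        # Assumption: a known meeting takes precedence over a topic search.
        return ["get_recording_resource"] if wants_recording else ["get_meeting_assets"]
    if has_topic:
        return ["search_meetings", "get_meeting_assets"]
    # Assumption: with no meeting and no topic, list recordings by user and date.
    return ["recordings_list"]


print(choose_tools(has_meeting=False, has_topic=True, wants_recording=False))
# ['search_meetings', 'get_meeting_assets']
```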

## Direct Downloads

If a returned recording resource includes a direct URL, fetch it with the same bearer token
used for the MCP calls. The URL is not public by default.
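
A minimal sketch of an authenticated download using the Python standard library. The token is
sent in an `Authorization: Bearer` header, and only over HTTPS to a host that you pass in as
trusted or a subdomain of it. The helper names, the example URL and host, and the token value
are hypothetical.

```python
import shutil
import urllib.request
from urllib.parse import urlparse


def build_download_request(url: str, token: str, trusted_host: str) -> urllib.request.Request:
    """Hypothetical helper: attach the bearer token only for trusted hosts."""
    parsed = urlparse(url)
    host = parsed.hostname or ""
    # Send the token only over HTTPS to the trusted host or its subdomains.
    if parsed.scheme != "https" or not (host == trusted_host or host.endswith(f".{trusted_host}")):
        raise ValueError(f"refusing to send token to {url!r}")
    request = urllib.request.Request(url)
    # An unredirected header is not copied onto requests that follow a redirect.
    request.add_unredirected_header("Authorization", f"Bearer {token}")
    return request


def download(url: str, token: str, trusted_host: str, destination: str) -> None:
    """Hypothetical helper: stream the response body to a file."""
    request = build_download_request(url, token, trusted_host)
    with urllib.request.urlopen(request, timeout=60) as response:
        with open(destination, "wb") as out:
            shutil.copyfileobj(response, out)


# Placeholder URL, token, and host; this only builds the request and sends nothing.
example = build_download_request("https://example.com/example-resource", "ACCESS_TOKEN", "example.com")
print(example.get_header("Authorization"))  # Bearer ACCESS_TOKEN
```

The host check and the unredirected header keep the token from reaching other domains. If a
redirect target also requires the token, validate its host and send a new request explicitly.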

## Troubleshooting

**`search_meetings` fails with missing scope:**
- add `meeting:read:search`

**`get_meeting_assets` fails with missing scope:**
- add `meeting:read:assets`

**`recordings_list` fails with missing scope:**
- add `cloud_recording:read:list_user_recordings`

**`get_recording_resource` fails with missing scope:**
- add `cloud_recording:read:content`
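
These scope errors can be caught before calling a tool by comparing the granted scopes with the
required ones. A minimal sketch, assuming the granted scopes are available as the space-separated
`scope` string used by OAuth 2.0. The `missing_scopes` helper is hypothetical.

```python
# Tool-to-scope mapping taken from the troubleshooting entries.
REQUIRED_SCOPE = {
    "search_meetings": "meeting:read:search",
    "get_meeting_assets": "meeting:read:assets",
    "recordings_list": "cloud_recording:read:list_user_recordings",
    "get_recording_resource": "cloud_recording:read:content",
}


def missing_scopes(tools: list[str], granted: str) -> list[str]:
    """Hypothetical helper: return required scopes absent from the granted string."""
    have = set(granted.split())  # Assumption: space-separated OAuth 2.0 scope string.
    return [REQUIRED_SCOPE[tool] for tool in tools if REQUIRED_SCOPE[tool] not in have]


print(missing_scopes(["search_meetings", "get_meeting_assets"], "meeting:read:search"))
# ['meeting:read:assets']
```

After adding a scope, expect to re-authorize, because an existing token usually keeps the scopes
it was issued with.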

**Search results are sparse or low quality:**
- enable Smart Recording and Meeting Summary
- widen the date window
- fall back to `recordings_list` if the user needs post-meeting recording content rather than a topic match
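
The last two steps (widen the window, then fall back) can be sketched as a retry loop. The
`call_tool` callable, its list return value, the widening steps, and the stub are all
assumptions for illustration; a real client would parse the MCP tool result instead.

```python
from collections.abc import Callable
from datetime import date, timedelta

# Assumption: call_tool(name, arguments) returns a list of matches.
CallTool = Callable[[str, dict], list]


def search_with_fallback(
    call_tool: CallTool, query: str, start: date, end: date, wants_recording: bool
) -> tuple[str, list]:
    """Hypothetical helper: widen the search window, then try recordings_list."""
    for extra_days in (0, 7, 30):  # Assumed steps; each moves the start date earlier.
        window = {
            "from": (start - timedelta(days=extra_days)).isoformat(),
            "to": end.isoformat(),
        }
        results = call_tool("search_meetings", {"q": query, "page_size": 20, **window})
        if results:
            return "search_meetings", results
    if wants_recording:
        # Reuse the widest window from the loop for the fallback.
        arguments = {"userId": "me", "page_size": 50, **window}
        return "recordings_list", call_tool("recordings_list", arguments)
    return "search_meetings", []


def stub_tool(name: str, arguments: dict) -> list:
    """Stand-in client: searches find nothing, the recording list has one entry."""
    return ["example-recording"] if name == "recordings_list" else []


outcome = search_with_fallback(
    stub_tool, "Q4 budget discussion", date(2026, 3, 1), date(2026, 3, 6), wants_recording=True
)
print(outcome)  # ('recordings_list', ['example-recording'])
```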
