# Error Codes — Zoom MCP Server

Errors can come from two layers: the MCP protocol layer itself, or the Zoom API request that
runs behind a tool call.

## MCP Protocol Errors

| Code | Message | Cause | Fix |
|------|---------|-------|-----|
| `-32001` | `Access token is required` | Missing Authorization header because the bundled connector has no token | Set `ZOOM_MCP_ACCESS_TOKEN`, then restart Claude Code or re-enable the plugin |
| `-32001` | `Invalid access token` | Token is expired, revoked, malformed, or missing required scopes | Refresh the token and verify the MCP-specific scopes |
| `-32602` | `Can not found tool: ... in this MCP Server` | Wrong tool name or wrong MCP server surface | Re-run `tools/list` and use the current live tool names for that endpoint |
| `-32603` | `Call handle error` | Missing required parameter or server-side call handling failure | Re-check required arguments against the live schema and retry |
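
Because `-32001` covers two different failures, a client should match on both the code and the
message. A minimal sketch, assuming errors arrive as standard JSON-RPC 2.0 `error` objects whose
`message` contains the text shown in the table; `KNOWN_ERRORS` and `suggest_fix` are hypothetical
names.

```python
from typing import Optional

# (code, message fragment, fix) rows taken from the table.
# Assumption: the live message contains the fragment verbatim.
KNOWN_ERRORS = [
    (-32001, "Access token is required",
     "Set ZOOM_MCP_ACCESS_TOKEN, then restart Claude Code or re-enable the plugin"),
    (-32001, "Invalid access token",
     "Refresh the token and verify the MCP-specific scopes"),
    (-32602, "Can not found tool",
     "Re-run tools/list and use the live tool names for that endpoint"),
    (-32603, "Call handle error",
     "Re-check required arguments against the live schema and retry"),
]


def suggest_fix(response: dict) -> Optional[str]:
    """Hypothetical helper: map a JSON-RPC response to a fix, or None if it has no error."""
    error = response.get("error")
    if error is None:
        return None
    message = error.get("message", "")
    for code, fragment, fix in KNOWN_ERRORS:
        # Both fields must match, since -32001 alone is ambiguous.
        if error.get("code") == code and fragment in message:
            return fix
    return f"Unlisted error {error.get('code')}: {message}"


response = {"jsonrpc": "2.0", "id": 1,
            "error": {"code": -32001, "message": "Invalid access token"}}
print(suggest_fix(response))  # Refresh the token and verify the MCP-specific scopes
```

Unlisted errors are passed through with their code and message rather than forced into the
nearest row.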

## Exact Scope Errors Observed in Testing

| Tool | Scope named in the missing-scope error |
|------|----------------------------------------|
| `search_meetings` | `meeting:read:search` |
| `get_meeting_assets` | `meeting:read:assets` or `meeting:read:assets:admin` |
| `recordings_list` | `cloud_recording:read:list_user_recordings` or admin/master variants |
| `get_recording_resource` | `cloud_recording:read:content` |
| `create_file_with_content` | `docs:write:import` worked with user OAuth; with Server-to-Server (S2S) OAuth, the runtime error named the alias `docs_import:write` |
| `get_file_content` | `docs:read:export` |
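
The same mapping can be checked locally before a call is sent. A minimal sketch, assuming the
granted scopes are available as a space-delimited OAuth `scope` string and that any one listed
scope is sufficient for its tool; `ACCEPTED_SCOPES` and `missing_scopes` are hypothetical names.

```python
# Scopes copied from the table. Assumption: any one scope in a set is sufficient.
ACCEPTED_SCOPES = {
    "search_meetings": {"meeting:read:search"},
    "get_meeting_assets": {"meeting:read:assets", "meeting:read:assets:admin"},
    # The admin/master variants are not spelled out in the table, so they are omitted.
    "recordings_list": {"cloud_recording:read:list_user_recordings"},
    "get_recording_resource": {"cloud_recording:read:content"},
    # User OAuth value only; the S2S alias is omitted.
    "create_file_with_content": {"docs:write:import"},
    "get_file_content": {"docs:read:export"},
}


def missing_scopes(tool: str, granted: str) -> list[str]:
    """Hypothetical helper: return the accepted scopes if none was granted, else []."""
    accepted = ACCEPTED_SCOPES[tool]  # Raises KeyError for tools not in the table.
    if accepted & set(granted.split()):
        return []
    return sorted(accepted)


granted = "cloud_recording:read:list_user_recordings meeting:read:assets:admin"
print(missing_scopes("get_meeting_assets", granted))      # []
print(missing_scopes("get_recording_resource", granted))  # ['cloud_recording:read:content']
```

The comparison is exact on purpose: a similarly named scope does not count as a match.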

## Recording and Transcript Failures

| Symptom | Likely cause | Fix |
|---------|-------------|-----|
| `get_recording_resource` fails on scope | Missing `cloud_recording:read:content` | Add the scope and mint a new token |
| Recording search/list works but transcript retrieval fails | Token has the list scope but not the content scope | Add `cloud_recording:read:content` and mint a new token |
| Fetching a returned resource URL fails with `401` | Bearer token not included on the follow-up fetch | Include the same bearer token on the direct request |
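
The follow-up fetch is an ordinary HTTP request outside the MCP session, so the token has to be
attached explicitly. A minimal sketch using the standard library, assuming the resource URL is
HTTPS and the token is the value of `ZOOM_MCP_ACCESS_TOKEN`; `build_request` and `fetch_resource`
are hypothetical names.

```python
import os
import urllib.error
import urllib.parse
import urllib.request


def build_request(url: str, token: str) -> urllib.request.Request:
    """Hypothetical helper: build a GET request that carries the bearer token."""
    # Assumption: resource URLs are HTTPS. Refuse to send the token in cleartext.
    if urllib.parse.urlparse(url).scheme != "https":
        raise ValueError("refusing to send a bearer token over a non-HTTPS URL")
    request = urllib.request.Request(url)
    # An unredirected header is sent on the first request only, not after a redirect.
    request.add_unredirected_header("Authorization", f"Bearer {token}")
    return request


def fetch_resource(url: str) -> bytes:
    """Hypothetical helper: download a resource URL with the same token used for MCP."""
    request = build_request(url, os.environ["ZOOM_MCP_ACCESS_TOKEN"])
    try:
        with urllib.request.urlopen(request, timeout=30) as reply:
            return reply.read()
    except urllib.error.HTTPError as err:
        if err.code == 401:
            raise RuntimeError("401 on resource fetch: check the bearer token") from err
        raise
```

`add_unredirected_header` keeps the token from being forwarded to a redirect target. If a redirect
target turns out to need the token, verify its host and resend the request explicitly.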

## Upstream API Validation Errors

A tool call can succeed at the MCP protocol layer and still carry an upstream Zoom API
validation error in its result payload.

Common upstream validation response:

| Tool | Error shape | Cause | Fix |
|------|-------------|-------|-----|
| `create_file_with_content` | `Upstream API returned error status code: 400 ... "message":"invalid param"` | Invalid parameter value such as a bogus `parent_id` | Fix the argument value and retry |
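
Checking only the JSON-RPC `error` field misses this case, so the result payload needs its own
check. A minimal sketch, assuming the upstream text arrives in MCP `text` content items under
`result.content` and follows the shape in the table; `upstream_error` is a hypothetical name.

```python
import re
from typing import Optional

# Patterns follow the error shape in the table.
STATUS_RE = re.compile(r"Upstream API returned error status code: (\d{3})")
MESSAGE_RE = re.compile(r'"message"\s*:\s*"([^"]*)"')


def upstream_error(response: dict) -> Optional[tuple[int, str]]:
    """Hypothetical helper: return (HTTP status, message) if the result holds an upstream error."""
    # Assumption: the error text is delivered in text content items.
    for item in response.get("result", {}).get("content", []):
        if item.get("type") != "text":
            continue
        text = item.get("text", "")
        status = STATUS_RE.search(text)
        if status:
            message = MESSAGE_RE.search(text)
            return int(status.group(1)), message.group(1) if message else ""
    return None


# The "..." stands in for the part of the message the table elides.
sample = 'Upstream API returned error status code: 400 ... "message":"invalid param"'
response = {"jsonrpc": "2.0", "id": 1,
            "result": {"content": [{"type": "text", "text": sample}]}}
print(upstream_error(response))  # (400, 'invalid param')
```

Retrying a `400` with the same arguments is unlikely to help; correct the value first.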

## Whiteboard Server Split

The Zoom MCP server (`mcp-us.zoom.us/mcp/zoom/streamable`), the Zoom Docs MCP server
(`mcp.zoom.us/mcp/docs/streamable`), and the Whiteboard MCP server
(`mcp-us.zoom.us/mcp/whiteboard/streamable`) are separate surfaces. Calling a tool on the wrong
surface is one cause of the `-32602` error.
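
One way to avoid calling the wrong surface is to route each tool by what `tools/list` returned
for each endpoint. A minimal sketch, assuming the endpoints use `https://` and that tool names
have already been collected per server; the server keys, `endpoints_for`, and the sample tool
names are hypothetical.

```python
# Hosts and paths come from this section; the https:// scheme is an assumption.
ENDPOINTS = {
    "zoom": "https://mcp-us.zoom.us/mcp/zoom/streamable",
    "docs": "https://mcp.zoom.us/mcp/docs/streamable",
    "whiteboard": "https://mcp-us.zoom.us/mcp/whiteboard/streamable",
}


def endpoints_for(tool: str, discovered: dict[str, set[str]]) -> list[str]:
    """Hypothetical helper: list the endpoints whose tools/list output included `tool`."""
    return [ENDPOINTS[server] for server, names in discovered.items() if tool in names]


# Hypothetical placeholder names; fill these from each endpoint's live tools/list result.
discovered = {"zoom": {"tool_a"}, "docs": {"tool_b"}, "whiteboard": {"tool_c"}}
print(endpoints_for("tool_b", discovered))  # ['https://mcp.zoom.us/mcp/docs/streamable']
print(endpoints_for("tool_z", discovered))  # []
```

An empty list means no discovered surface exposes that name, which points to a stale or
mistyped tool name.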

Use the dedicated Whiteboard MCP skill for Whiteboard-specific auth, scopes, and identifier mapping:
- [../whiteboard/SKILL.md](../whiteboard/SKILL.md)

## Debugging Checklist

1. Confirm the client can discover the current MCP tool list through `tools/list`.
2. Confirm the bearer token is fresh.
3. Verify the exact MCP-specific scopes, not just adjacent REST scopes.
4. Re-discover the target meeting or recording (for example, with `search_meetings` or `recordings_list`) instead of reusing guessed IDs.
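
The four steps can be run as one preflight check. A minimal sketch, assuming the caller already
holds the live tool names, the token expiry as a Unix timestamp, the granted scopes, and the IDs
from a fresh lookup; `preflight`, its parameters, and the sample IDs are hypothetical.

```python
import time
from typing import Optional


def preflight(tool: str, live_tools: set[str], expires_at: float,
              granted: set[str], accepted: set[str],
              target_id: str, discovered_ids: set[str],
              now: Optional[float] = None) -> list[str]:
    """Hypothetical helper: return one message per failed checklist step."""
    now = time.time() if now is None else now
    problems = []
    if tool not in live_tools:        # Step 1: name must appear in tools/list.
        problems.append(f"{tool} is not in tools/list")
    if expires_at <= now:             # Step 2: catches expiry only, not revocation.
        problems.append("bearer token is expired")
    if not granted & accepted:        # Step 3: exact scope match required.
        problems.append(f"missing one of: {', '.join(sorted(accepted))}")
    if target_id not in discovered_ids:  # Step 4: ID must come from a fresh lookup.
        problems.append(f"{target_id} was not returned by discovery")
    return problems


# Hypothetical inputs: valid tool and token, list scope only, guessed ID.
problems = preflight(
    tool="get_recording_resource",
    live_tools={"get_recording_resource", "recordings_list"},
    expires_at=2000.0,
    granted={"cloud_recording:read:list_user_recordings"},
    accepted={"cloud_recording:read:content"},
    target_id="guessed-id",
    discovered_ids={"discovered-id"},
    now=1000.0,
)
for problem in problems:
    print(problem)
# missing one of: cloud_recording:read:content
# guessed-id was not returned by discovery
```

Collecting every failure instead of stopping at the first one avoids a separate retry for each
problem.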
