# Tool Reference — Zoom MCP Servers

This reference lists the tools available on the bundled Zoom MCP servers. Treat the raw server
tool names as authoritative.
Some MCP clients namespace them in the UI, for example `zoom-mcp:recordings_list` or
`zoom-docs-mcp:create_file_with_content`.
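
A minimal sketch of recovering the raw name from a namespaced one, assuming the client uses the
`server:tool` form shown above. The helper name `raw_tool_name` is hypothetical, and other
clients may use a different separator.

```python
def raw_tool_name(display_name: str) -> str:
    """Hypothetical helper: drop a `server:` prefix and return the raw tool name."""
    # Assumption: the client separates server and tool with a colon.
    # A name with no colon is returned unchanged.
    return display_name.rsplit(":", 1)[-1]


print(raw_tool_name("zoom-mcp:recordings_list"))  # recordings_list
print(raw_tool_name("get_file_content"))  # get_file_content
```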

This reference is based on the current documented and observed tool surfaces of:
- `https://mcp-us.zoom.us/mcp/zoom/streamable`
- `https://mcp.zoom.us/mcp/docs/streamable`

If this reference and a server disagree, treat the live MCP `tools/list` response as the
authoritative source for the current tool list and schemas.
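
A minimal sketch of collecting schemas from `tools/list`, following MCP's cursor-based
pagination. It assumes an already initialized, authenticated session behind a hypothetical
`send` callable that takes one JSON-RPC request and returns the parsed response. The names
`list_tool_schemas` and `fake_send` and the stub's contents are illustrative only.

```python
from typing import Callable, Optional


def list_tool_schemas(send: Callable[[dict], dict]) -> dict:
    """Hypothetical helper: map each tool name to its input schema."""
    schemas = {}
    cursor: Optional[str] = None
    request_id = 1
    while True:
        request = {"jsonrpc": "2.0", "id": request_id, "method": "tools/list"}
        if cursor is not None:
            request["params"] = {"cursor": cursor}
        # Assumption: `send` handles transport and auth and returns a success response.
        result = send(request)["result"]
        for tool in result["tools"]:
            schemas[tool["name"]] = tool["inputSchema"]
        cursor = result.get("nextCursor")
        if cursor is None:  # No cursor means this was the last page.
            return schemas
        request_id += 1


def fake_send(request: dict) -> dict:
    """Stub transport for illustration; not a real server response."""
    tool = {"name": "recordings_list", "inputSchema": {"type": "object"}}
    return {"jsonrpc": "2.0", "id": request["id"], "result": {"tools": [tool]}}


print(sorted(list_tool_schemas(fake_send)))  # ['recordings_list']
```

Run it once per endpoint, since each server reports only its own tools.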

## Main Zoom MCP Server Tools

The main Zoom MCP server exposes these tools:

- `get_meeting_assets`
- `search_meetings`
- `get_recording_resource`
- `recordings_list`

When probed live, the server did **not** expose older inferred tool names such as
`list_meetings`, `get_meeting`, `create_meeting`, `get_user_profile`, `list_available_tools`,
or `get_tool_details`.

## Supported Scope Families Advertised by Zoom MCP

Protected-resource metadata for the main Zoom MCP server advertised these scope families:
- `ai_companion:read:search`
- `meeting:read:assets`
- `meeting:read:search`
- `cloud_recording:read:content`
- `cloud_recording:read:list_user_recordings`
- `docs:write:import`
- `docs:read:export`
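
A minimal sketch of a pre-flight scope check, using the verified scope this reference lists for
each tool. It assumes the granted scopes are available as a space-delimited string, as in a
standard OAuth 2.0 token response. `TOOL_SCOPES` and `missing_scopes` are hypothetical names.

```python
# Verified scope per tool, as listed in this reference.
TOOL_SCOPES = {
    "search_meetings": "meeting:read:search",
    "get_meeting_assets": "meeting:read:assets",
    "recordings_list": "cloud_recording:read:list_user_recordings",
    "get_recording_resource": "cloud_recording:read:content",
    "create_file_with_content": "docs:write:import",
    "get_file_content": "docs:read:export",
}


def missing_scopes(tools: list, granted: str) -> list:
    """Hypothetical helper: return the scopes `tools` need that were not granted."""
    # Assumption: `granted` is a space-delimited OAuth scope string.
    have = set(granted.split())
    need = {TOOL_SCOPES[tool] for tool in tools}
    return sorted(need - have)


print(missing_scopes(["search_meetings", "get_meeting_assets"], "meeting:read:search"))
# ['meeting:read:assets']
```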

## Zoom Docs MCP Server Tools

The dedicated Zoom Docs MCP server exposes these documented tools:

- `create_file_with_content`
- `get_file_content`

### `create_file_with_content`

Create a Zoom Docs document from Markdown content.

**Verified scope:** `docs:write:import`

| Parameter | Type | Required | Description |
|-----------|------|----------|-------------|
| `content` | string | **Yes** | Markdown-formatted content |
| `file_name` | string | No | Name of the new document |
| `parent_id` | string | No | Parent file/folder ID; omit to place under My Docs |

Successful calls return:
- `file_id`
- `file_link`
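
A minimal sketch of the MCP `tools/call` request for this tool, sending optional parameters only
when they are set. The helper `create_doc_request` and the sample values are hypothetical, and
delivering the request to the Docs server is left to the client.

```python
import json
from typing import Optional


def create_doc_request(
    content: str,
    file_name: Optional[str] = None,
    parent_id: Optional[str] = None,
    request_id: int = 1,
) -> dict:
    """Hypothetical helper: build a `tools/call` request for `create_file_with_content`."""
    arguments = {"content": content}
    if file_name is not None:
        arguments["file_name"] = file_name
    if parent_id is not None:  # Omitting `parent_id` places the file under My Docs.
        arguments["parent_id"] = parent_id
    return {
        "jsonrpc": "2.0",
        "id": request_id,
        "method": "tools/call",
        "params": {"name": "create_file_with_content", "arguments": arguments},
    }


# Sample values for illustration only.
request = create_doc_request("# Notes\n\n- Item one", file_name="Weekly notes")
print(json.dumps(request, indent=2))
```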

### `get_file_content`

Retrieve a Zoom Docs document in Markdown format.

**Verified scope:** `docs:read:export`

| Parameter | Type | Required | Description |
|-----------|------|----------|-------------|
| `fileId` | string | **Yes** | The unique identifier of the document file |
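
The two Docs tools spell the identifier differently: creation returns `file_id`, while retrieval
expects `fileId`. A minimal sketch of a create-then-read round trip, assuming the returned
`file_id` is accepted as `fileId` and that a hypothetical `call_tool(name, arguments)` returns
the tool result already parsed into a dict.

```python
from typing import Callable


def create_then_read(call_tool: Callable[[str, dict], dict], markdown: str) -> dict:
    """Hypothetical helper: create a document, then fetch it back."""
    created = call_tool("create_file_with_content", {"content": markdown})
    # Assumption: the snake_case `file_id` result is valid as the camelCase `fileId` input.
    return call_tool("get_file_content", {"fileId": created["file_id"]})


calls = []


def fake_call_tool(name: str, arguments: dict) -> dict:
    """Stub that records each call; its return value is a placeholder."""
    calls.append((name, arguments))
    return {"file_id": "example-id"}


create_then_read(fake_call_tool, "# Notes")
print(calls[1])  # ('get_file_content', {'fileId': 'example-id'})
```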

## Meeting Discovery and Assets

### `search_meetings`

Read-only search tool for semantic meeting discovery.

**Verified scope:** `meeting:read:search`

| Parameter | Type | Required | Description |
|-----------|------|----------|-------------|
| `q` | string | No | Search query keyword |
| `from` | string | No | UTC start datetime |
| `to` | string | No | UTC end datetime |
| `page_size` | integer | No | Results per page; default `50`, max `300` |
| `next_page_token` | string | No | Pagination token; expires in 15 minutes |

### `get_meeting_assets`

Read-only meeting asset hub. Retrieves meeting summary, recording, whiteboards, Zoom Docs,
and related artifacts for a specific meeting.

**Verified scope:** `meeting:read:assets`

| Parameter | Type | Required | Description |
|-----------|------|----------|-------------|
| `meetingId` | string | **Yes** | Numeric meeting number or UUID; the schema prefers UUID when available |

**Important live-schema notes:**
- UUID-style values may require double URL encoding when they contain `/` or `//`.
- The tool description strongly prefers that the user explicitly select the meeting when choosing from search results.
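
A minimal sketch of the double-encoding rule: percent-encode the value twice
when it contains `/` or `//`. The helper `encode_meeting_id` and the sample IDs
are hypothetical.

```python
from urllib.parse import quote


def encode_meeting_id(meeting_id: str) -> str:
    """Hypothetical helper: double-encode IDs that contain `/` or `//`."""
    # Any `/` (which also covers `//`) triggers double encoding; other values are encoded once.
    if "/" not in meeting_id:
        return quote(meeting_id, safe="")
    # safe="" is needed because quote() leaves `/` unescaped by default.
    return quote(quote(meeting_id, safe=""), safe="")


print(encode_meeting_id("/abc=="))  # %252Fabc%253D%253D
print(encode_meeting_id("123456789"))  # 123456789
```

The second pass turns each `%` from the first pass into `%25`, so `/` becomes `%2F` and then
`%252F`.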

## Recordings

### `recordings_list`

List cloud recordings for a user.

**Verified scope:** `cloud_recording:read:list_user_recordings`

| Parameter | Type | Required | Description |
|-----------|------|----------|-------------|
| `userId` | string | **Yes** | User ID; `me` is commonly accepted with user-level OAuth |
| `from` | string | No | Start date |
| `to` | string | No | End date |
| `meeting_id` | integer | No | Filter by meeting number |
| `trash` | boolean | No | Include trashed recordings |
| `trash_type` | string | No | Trash filter category |
| `mc` | string | No | Additional recording filter flag from the live schema |
| `page_size` | integer | No | Results per page; default `30`, max `300` |
| `next_page_token` | string | No | Pagination token |
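
A minimal sketch of building arguments for a date-bounded listing. It assumes `from` and `to`
take `YYYY-MM-DD` dates and that `me` is accepted for the current token. The helper
`recordings_list_args` is hypothetical and covers only a subset of the parameters.

```python
from datetime import date
from typing import Optional


def recordings_list_args(
    start: date,
    end: date,
    user_id: str = "me",  # Assumption: user-level OAuth token.
    meeting_id: Optional[int] = None,
    page_size: int = 30,
) -> dict:
    """Hypothetical helper: build arguments for `recordings_list`."""
    if not 1 <= page_size <= 300:
        raise ValueError("page_size must be between 1 and 300")
    arguments = {
        "userId": user_id,  # camelCase, unlike `meeting_id` and `page_size`.
        "from": start.isoformat(),  # Assumption: YYYY-MM-DD.
        "to": end.isoformat(),
        "page_size": page_size,
    }
    if meeting_id is not None:
        arguments["meeting_id"] = meeting_id  # Integer meeting number, not a UUID.
    return arguments


print(recordings_list_args(date(2025, 1, 1), date(2025, 1, 31)))
# {'userId': 'me', 'from': '2025-01-01', 'to': '2025-01-31', 'page_size': 30}
```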

### `get_recording_resource`

Retrieve recording assets for a specific meeting, including transcript, summary, and playback
resources.

**Verified scope:** `cloud_recording:read:content`

| Parameter | Type | Required | Description |
|-----------|------|----------|-------------|
| `meetingId` | string | **Yes** | Meeting UUID or recording-capable identifier |
| `types` | string | No | Resource type selector |
| `clip_num` | integer | No | Clip number / segment selector |
| `play_time` | integer | No | Playback position |
| `raw_passcode` | string | No | Plaintext recording passcode |
| `encode_passcode` | string | No | Encoded recording passcode |

**The output shape in the live schema includes resource families such as:**
- transcript timelines
- summaries
- next steps
- play URLs
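
A minimal sketch of building arguments that rejects parameter names missing from the table above.
The helper `recording_resource_args` and the sample ID are hypothetical, and valid `types` values should
come from the live schema.

```python
# Optional parameters listed for `get_recording_resource`.
OPTIONAL_PARAMS = {"types", "clip_num", "play_time", "raw_passcode", "encode_passcode"}


def recording_resource_args(meeting_id: str, **options) -> dict:
    """Hypothetical helper: build arguments for `get_recording_resource`."""
    unknown = set(options) - OPTIONAL_PARAMS
    if unknown:
        raise ValueError(f"unknown parameters: {sorted(unknown)}")
    # Drop unset options so they are not sent as null.
    provided = {key: value for key, value in options.items() if value is not None}
    return {"meetingId": meeting_id, **provided}


print(recording_resource_args("example-uuid", clip_num=1, types=None))
# {'meetingId': 'example-uuid', 'clip_num': 1}
```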

## Discovery Notes

- Discovery happens through the MCP `tools/list` method, not through a dedicated Zoom utility tool.
- Re-run `tools/list` whenever you need to confirm whether the current tool list has changed.
- Do not rely on older examples that use `query`, `startDate`, `endDate`, or `pageSize`; the current live schema uses `q`, `from`, `to`, and `page_size` instead.
- Do not rely on older examples that route Docs creation through the main `zoom-mcp` server; Zoom Docs now has a dedicated `zoom-docs-mcp` server in this plugin.
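
A minimal sketch of updating an older example to match these notes. It assumes the old parameter
names map one-to-one onto the new ones in the order listed and that values need no conversion.
`modernize_call` and its lookup tables are hypothetical.

```python
# Assumption: a one-to-one rename, in the order the notes list the names.
RENAMED_PARAMS = {
    "query": "q",
    "startDate": "from",
    "endDate": "to",
    "pageSize": "page_size",
}
DOCS_TOOLS = {"create_file_with_content", "get_file_content"}


def modernize_call(tool: str, arguments: dict) -> tuple:
    """Hypothetical helper: return (server, arguments) using current names."""
    # Docs tools live on the dedicated server; anything else is sent to the main one.
    server = "zoom-docs-mcp" if tool in DOCS_TOOLS else "zoom-mcp"
    renamed = {RENAMED_PARAMS.get(key, key): value for key, value in arguments.items()}
    return server, renamed


print(modernize_call("search_meetings", {"query": "roadmap", "pageSize": 10}))
# ('zoom-mcp', {'q': 'roadmap', 'page_size': 10})
```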
