# Common Errors — Zoom MCP Server

Diagnostic guide for the most frequent issues when using the Zoom MCP server.

## Authentication Issues

### `Access token is required` (`-32001`)

**Cause:** The bundled connector does not have a token available, so no Authorization header is
sent to the Zoom MCP endpoint.

**Fix:** Set `ZOOM_MCP_ACCESS_TOKEN` and restart Claude Code or re-enable the plugin.

```bash
export ZOOM_MCP_ACCESS_TOKEN="YOUR_ACCESS_TOKEN"
```
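
A minimal sketch for confirming the variable before restarting, assuming Claude Code inherits
its environment from the shell that launches it. The `check_zoom_token` helper is hypothetical.

```bash
# Hypothetical helper: succeeds only if the token is exported, non-empty,
# and no longer the placeholder value.
check_zoom_token() {
  local token
  # printenv runs as a child process, so it sees only exported variables.
  token=$(printenv ZOOM_MCP_ACCESS_TOKEN) || token=""
  if [ -z "$token" ] || [ "$token" = "YOUR_ACCESS_TOKEN" ]; then
    echo "token missing, not exported, or still the placeholder" >&2
    return 1
  fi
  # Report the length only, so the secret never reaches the terminal.
  echo "token exported (${#token} characters)"
}
```

Run `check_zoom_token` in the same shell you use to start Claude Code. A variable assigned
without `export` fails the check because child processes cannot see it.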

### `Invalid access token` (`-32001`)

**Cause:** The access token expired, was revoked, or does not contain the exact MCP scopes needed
for the tool you called.

**Fix:** Refresh the token, update `ZOOM_MCP_ACCESS_TOKEN`, and restart Claude Code. Then verify
that the token carries the MCP-specific granular scopes listed under Scope Issues.
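
One possible way to refresh, assuming the token came from a Zoom OAuth app that issued a refresh
token and that `https://zoom.us/oauth/token` is its token endpoint. The helper name and the
`ZOOM_CLIENT_ID` and `ZOOM_CLIENT_SECRET` variables are hypothetical.

```bash
# Hypothetical helper: exchange a refresh token for a new access token.
# Assumptions: OAuth refresh_token grant, the zoom.us token endpoint, and app
# credentials stored in ZOOM_CLIENT_ID and ZOOM_CLIENT_SECRET.
refresh_zoom_token() {
  # -u sends the client credentials as HTTP Basic auth; the JSON response goes to stdout.
  curl -sS -X POST "https://zoom.us/oauth/token" \
    -u "${ZOOM_CLIENT_ID:?}:${ZOOM_CLIENT_SECRET:?}" \
    --data-urlencode "grant_type=refresh_token" \
    --data-urlencode "refresh_token=${1:?missing refresh token}"
}
```

Copy `access_token` from the response into `ZOOM_MCP_ACCESS_TOKEN`. If the response includes a
new `refresh_token`, store it for the next refresh.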

## Scope Issues

Each entry lists the scope the access token must carry for that tool call to succeed.

### `search_meetings` fails on scope

**Server-required scope:** `meeting:read:search`

### `get_meeting_assets` fails on scope

**Server-required scope:** `meeting:read:assets`

### `recordings_list` fails on scope

**Server-required scope:** `cloud_recording:read:list_user_recordings`

### `get_recording_resource` fails on scope

**Server-required scope:** `cloud_recording:read:content`

### `create_file_with_content` fails on scope

**Required scope:** `docs:write:import`

### `get_file_content` fails on scope

**Required scope:** `docs:read:export`
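
The tool-to-scope mapping above can be turned into a quick local check. This sketch assumes you
have the token's granted scopes as a space-separated string; both helper names are hypothetical.

```bash
# Hypothetical helper: print the scope this guide lists for a tool.
required_scope() {
  case "$1" in
    search_meetings)          echo "meeting:read:search" ;;
    get_meeting_assets)       echo "meeting:read:assets" ;;
    recordings_list)          echo "cloud_recording:read:list_user_recordings" ;;
    get_recording_resource)   echo "cloud_recording:read:content" ;;
    create_file_with_content) echo "docs:write:import" ;;
    get_file_content)         echo "docs:read:export" ;;
    *) echo "unknown tool: $1" >&2; return 2 ;;
  esac
}

# Hypothetical helper: check_scope TOOL "GRANTED SCOPES"
# Assumption: granted scopes are separated by single spaces.
check_scope() {
  local needed
  needed=$(required_scope "$1") || return 2
  # Padding with spaces forces an exact match instead of a substring match.
  case " $2 " in
    *" $needed "*) echo "ok: $needed" ;;
    *) echo "missing: $needed"; return 1 ;;
  esac
}
```

For example, `check_scope recordings_list "meeting:read:search meeting:read:assets"` prints
`missing: cloud_recording:read:list_user_recordings`.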

## Search and Retrieval Issues

### Semantic search returns no useful results

**Common causes:**
- AI Companion features were not enabled for those meetings
- the query is too narrow
- the date window is too narrow
- the meeting is easier to locate through `recordings_list`

**Fixes:**
- enable Smart Recording and Meeting Summary
- widen `from` and `to`
- try shorter search terms
- fall back to `recordings_list`

### Meeting assets retrieval fails even with a valid token

Most often this means one of the following:
- the token is missing the `meeting:read:assets` scope
- `meetingId` was guessed instead of set to the meeting's actual UUID or numeric ID
- the user does not have access to that meeting's assets

### Recording-oriented retrieval fails

If `get_recording_resource` cannot find the target:
- call `recordings_list` first
- pass the identifier returned by that live listing
- do not assume the scheduled meeting number is the identifier the recording tools use
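
The list-then-fetch order can be sketched with `jq`, assuming the `recordings_list` response is
saved as plain JSON and returns text content. The helper names are hypothetical, and `meetingId`
as the argument name for `get_recording_resource` is an assumption to confirm with `tools/list`.

```bash
# Hypothetical helper: print the text content of a saved tools/call response,
# so the real identifier can be read from the listing.
show_tool_text() {
  jq -r '.result.content[] | select(.type == "text") | .text' "$1"
}

# Hypothetical helper: build the follow-up request from that identifier.
# Assumption: the argument is named meetingId. jq handles the JSON escaping.
recording_request() {
  jq -nc --arg id "$1" '{
    jsonrpc: "2.0", id: 2, method: "tools/call",
    params: {name: "get_recording_resource", arguments: {meetingId: $id}}
  }'
}
```

Copy the identifier verbatim from the `show_tool_text` output into `recording_request`.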

### Direct resource download returns `401`

**Cause:** Returned resource URLs still require the bearer token.

**Fix:** Include `Authorization: Bearer YOUR_TOKEN` when fetching the URL directly.
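
A minimal sketch with `curl`, assuming the token in `ZOOM_MCP_ACCESS_TOKEN` is the one the
resource URL accepts. The `download_resource` helper is hypothetical.

```bash
# Hypothetical helper: download_resource URL OUTPUT_FILE
# Assumption: the MCP access token also authorizes the resource URL.
download_resource() {
  # -f exits non-zero on HTTP errors such as 401 instead of saving the error body.
  # -L follows redirects.
  curl -fsSL \
    -H "Authorization: Bearer ${ZOOM_MCP_ACCESS_TOKEN:?}" \
    -o "$2" "$1"
}
```

Current `curl` releases do not forward the `Authorization` header when a redirect changes hosts,
so a `401` that persists is worth inspecting with `curl -v`.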

## Connection Issues

### `Can not found tool: ... in this MCP Server` (`-32602`)

**Cause:** The requested tool does not exist on the active MCP server, or the request was
sent to the wrong MCP surface.

**Fix:**
- confirm the request goes to the right endpoint:
  - Zoom MCP: `https://mcp-us.zoom.us/mcp/zoom/streamable`
  - Zoom Docs MCP: `https://mcp.zoom.us/mcp/docs/streamable`
  - Whiteboard MCP: `https://mcp-us.zoom.us/mcp/whiteboard/streamable`
- re-run `tools/list` against that endpoint
- use the current tool names exposed by that server
- if the request is Zoom Docs-specific, use the dedicated Docs MCP server
- if the request is Whiteboard-specific, route to [../whiteboard/SKILL.md](../whiteboard/SKILL.md)

### MCP server not appearing in the client

**Fix:**
- confirm the plugin is enabled
- confirm `ZOOM_MCP_ACCESS_TOKEN` is set
- restart Claude Code so the bundled MCP server restarts

## Parameter and Call-Handling Issues

### `Call handle error` (`-32603`)

**Cause:** The tool call was accepted at the protocol layer, but the server failed while
handling the call. One observed case was calling `recordings_list` without the
required arguments.

**Fix:**
- re-check required parameters against the live schema from `tools/list`
- retry with the missing arguments added
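
The schema check can be scripted. This sketch assumes the `tools/list` response is saved as plain
JSON, that required parameters appear in each tool's `inputSchema.required`, and that `jq` is
installed. The helper names are hypothetical.

```bash
# Hypothetical helper: required_args TOOLS_JSON_FILE TOOL_NAME
# Prints the tool's required argument names on one line, separated by spaces.
required_args() {
  jq -r --arg t "$2" \
    '.result.tools[] | select(.name == $t) | (.inputSchema.required // []) | join(" ")' "$1"
}

# Hypothetical helper: missing_args "REQUIRED NAMES" "SENT NAMES"
# Prints each required name that was not sent, one per line.
missing_args() {
  local name
  # $1 is unquoted on purpose so the shell splits it into names.
  for name in $1; do
    case " $2 " in
      *" $name "*) ;;
      *) echo "$name" ;;
    esac
  done
}
```

For example, `missing_args "$(required_args tools.json recordings_list)" "from to"` lists what to
add before retrying, where `tools.json` and the sent names are placeholders.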

### Upstream `400 invalid param`

**Cause:** The MCP tool reached the downstream Zoom API, but one of the passed arguments was
invalid. One observed case was calling `create_file_with_content` with a
bogus `parent_id`.

**Fix:**
- remove the bad argument or replace it with a valid value
- retry the tool call
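
One way to isolate the bad argument is to drop it from the request and retry, assuming the
`tools/call` request is saved as JSON, the argument is optional, and `jq` is installed. The
`drop_arg` helper is hypothetical.

```bash
# Hypothetical helper: drop_arg REQUEST_JSON_FILE ARGUMENT_NAME
# Prints the request with one tool argument removed; the file is not modified.
# Assumption: the argument is optional, so the request stays valid without it.
drop_arg() {
  jq -c --arg k "$2" 'del(.params.arguments[$k])' "$1"
}
```

If the request from `drop_arg request.json parent_id` succeeds, `parent_id` was likely the
invalid value. The `request.json` file name is a placeholder.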
