---
name: zoom-mcp/whiteboard
description: |
  Guidance for the bundled Zoom Whiteboard MCP connector. Use for Whiteboard MCP auth,
  endpoints, ID mapping, and tool workflows such as list_whiteboards and get_a_whiteboard.
  Prefer this skill when the request is specifically about Whiteboard MCP rather than general Zoom MCP.
user-invocable: false
triggers:
  - "whiteboard mcp"
  - "zoom whiteboard mcp"
  - "zoom mcp whiteboard"
  - "zoom whiteboard tools"
  - "list zoom whiteboards"
  - "get zoom whiteboard"
  - "zoom whiteboard id"
  - "zoom wb/db"
---

# Zoom MCP Whiteboard

Dedicated guidance for Zoom's Whiteboard MCP server.

## Endpoints

| Transport | URL |
|-----------|-----|
| Streamable HTTP (recommended) | `https://mcp-us.zoom.us/mcp/whiteboard/streamable` |
| SSE (fallback) | `https://mcp-us.zoom.us/mcp/whiteboard/sse` |

## Authentication

- **User OAuth with Whiteboard scopes** is the verified working path for `list_whiteboards`
  and `get_a_whiteboard`.
- **Server-to-Server (S2S) OAuth** can reach the Whiteboard MCP gateway and complete
  `tools/list`, but that alone does not prove tools will run: validate tool execution
  separately for your app and its Whiteboard scopes.
- Practical rule: start with **user OAuth** for Whiteboard MCP unless you have already
  proven that your S2S app can mint a token with the required Whiteboard scopes and
  execute tools with it.
- The bundled connector expects the token in `ZOOM_WHITEBOARD_MCP_ACCESS_TOKEN`.
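
A minimal sketch of how a client might pair that token with one of the endpoints above. The
URLs and the environment variable name come from this document; the `connection_settings`
helper is hypothetical, and sending the token as a standard OAuth 2.0 `Authorization: Bearer`
header is an assumption.

```python
import os
from typing import Dict, Mapping, Optional, Tuple

ENDPOINTS = {
    "streamable": "https://mcp-us.zoom.us/mcp/whiteboard/streamable",  # recommended
    "sse": "https://mcp-us.zoom.us/mcp/whiteboard/sse",  # fallback
}
TOKEN_VAR = "ZOOM_WHITEBOARD_MCP_ACCESS_TOKEN"


def connection_settings(
    transport: str = "streamable",
    env: Optional[Mapping[str, str]] = None,
) -> Tuple[str, Dict[str, str]]:
    """Hypothetical helper: return the endpoint URL and auth headers for a transport."""
    source = os.environ if env is None else env
    token = source.get(TOKEN_VAR, "").strip()
    if not token:
        # Fail early with a clear message instead of sending an unauthenticated request.
        raise RuntimeError(f"{TOKEN_VAR} is not set")
    # Assumption: the gateway accepts the token as an OAuth 2.0 bearer token.
    return ENDPOINTS[transport], {"Authorization": f"Bearer {token}"}
```

The helper defaults to Streamable HTTP; pass `transport="sse"` only when you need the fallback.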

Reference: [references/authentication-and-identifiers.md](references/authentication-and-identifiers.md)

## Required Scopes

Whiteboard MCP read scopes:
- `whiteboard:read:list_whiteboards`
- `whiteboard:read:whiteboard`

Whiteboard write scope advertised by the gateway:
- `whiteboard:write:whiteboard`
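
A small preflight check can catch a missing scope before any tool call. This sketch takes
the granted scopes as a space-separated string (the OAuth 2.0 `scope` format) and checks
them against the read scopes; `missing_scopes` is a hypothetical helper.

```python
from typing import List

READ_SCOPES = {"whiteboard:read:list_whiteboards", "whiteboard:read:whiteboard"}


def missing_scopes(granted: str) -> List[str]:
    """Hypothetical helper: list read scopes absent from a space-separated string."""
    return sorted(READ_SCOPES - set(granted.split()))


print(missing_scopes("whiteboard:read:whiteboard"))
# ['whiteboard:read:list_whiteboards']
```

An empty result means only that the scopes were granted; it does not replace a real tool call
as proof that execution works.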

## Whiteboard ID Mapping

For Whiteboard MCP, use the identifier from the URL segment after `/wb/db/`, not the numeric
segment after `/p/`.

Example:

```text
https://us05whiteboard.zoom.us/wb/db/6iktP8hJT3e5qaCuwFuAGg/p/180968285929472
                                     ^^^^^^^^^^^^^^^^^^^^^^   ^^^^^^^^^^^^^^^
                                     whiteboard_id            page/subresource id
```
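
The mapping rule can be sketched as a small parser that returns the path segment after
`/wb/db/`. The function name `whiteboard_id_from_url` is hypothetical, and the sketch assumes
URLs follow the shape of the example above.

```python
from urllib.parse import urlparse


def whiteboard_id_from_url(url: str) -> str:
    """Hypothetical helper: return the path segment that follows /wb/db/."""
    # Parsing the path first drops any query string or fragment.
    parts = [part for part in urlparse(url).path.split("/") if part]
    for i in range(len(parts) - 2):
        if parts[i] == "wb" and parts[i + 1] == "db":
            return parts[i + 2]
    raise ValueError(f"no /wb/db/<id> segment in {url!r}")


example = "https://us05whiteboard.zoom.us/wb/db/6iktP8hJT3e5qaCuwFuAGg/p/180968285929472"
print(whiteboard_id_from_url(example))  # 6iktP8hJT3e5qaCuwFuAGg
```

Matching on the `wb`/`db` pair, rather than taking the last segment, avoids returning the
numeric page ID by mistake.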

## Available Tools

The current Whiteboard MCP tool surface is:

- `create_a_whiteboard_for_brainstorming`
- `list_whiteboards`
- `create_a_whiteboard`
- `get_a_whiteboard`
- `create_a_whiteboard_by_script`
- `update_a_whiteboard_metadata`
- `create_a_whiteboard_for_meeting_summary`
- `create_a_whiteboard_for_strategy_analysis`

Some MCP clients namespace server tools in the UI. Treat the raw tool names above as
authoritative.
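
One way to map a namespaced display name back to its raw tool name is a suffix match, sketched
below. It assumes the client adds a prefix ending in a non-alphanumeric separator; the
`raw_tool_name` helper and the sample `zoom-whiteboard__` prefix are hypothetical.

```python
from typing import Optional

RAW_TOOLS = (
    "create_a_whiteboard_for_brainstorming",
    "list_whiteboards",
    "create_a_whiteboard",
    "get_a_whiteboard",
    "create_a_whiteboard_by_script",
    "update_a_whiteboard_metadata",
    "create_a_whiteboard_for_meeting_summary",
    "create_a_whiteboard_for_strategy_analysis",
)


def raw_tool_name(display_name: str) -> Optional[str]:
    """Hypothetical helper: strip a client namespace prefix, or return None if unknown."""
    for tool in RAW_TOOLS:
        if display_name.endswith(tool):
            prefix = display_name[: -len(tool)]
            # Accept an exact match, or a prefix that ends in a separator such as _ . : /
            if not prefix or not prefix[-1].isalnum():
                return tool
    return None


# The prefix here is a made-up example of client namespacing.
print(raw_tool_name("zoom-whiteboard__get_a_whiteboard"))  # get_a_whiteboard
```

A suffix match is safer than a substring match here, because `create_a_whiteboard` is a prefix
of four other tool names.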

Reference: [references/tools.md](references/tools.md)

## Read Workflow

1. Use a user OAuth token with the Whiteboard read scopes.
2. Call `list_whiteboards` to discover accessible whiteboards and confirm the correct `whiteboard_id`.
3. Call `get_a_whiteboard` with that `whiteboard_id`.
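
The fetch call in this workflow can be sketched as an MCP `tools/call` JSON-RPC message. The
`tool_call` helper is hypothetical, and `get_a_whiteboard` retrieves a whiteboard by
`whiteboard_id`. Confirm the arguments against the input schema returned by `tools/list`.

```python
import itertools
import json
from typing import Any, Dict

_request_ids = itertools.count(1)  # unique JSON-RPC id per request


def tool_call(name: str, arguments: Dict[str, Any]) -> Dict[str, Any]:
    """Hypothetical helper: build an MCP tools/call request body."""
    return {
        "jsonrpc": "2.0",
        "id": next(_request_ids),
        "method": "tools/call",
        "params": {"name": name, "arguments": arguments},
    }


# Fetch step, using the whiteboard_id confirmed through list_whiteboards.
get_request = tool_call("get_a_whiteboard", {"whiteboard_id": "6iktP8hJT3e5qaCuwFuAGg"})

print(json.dumps(get_request))
```

The sketch only builds the message body. An MCP client normally performs the `initialize`
handshake and handles the transport and token before sending it.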

## Chaining

- Parent MCP skill: [../SKILL.md](../SKILL.md)
- OAuth guidance: [../concepts/oauth-setup.md](../concepts/oauth-setup.md)
- General routing: [../../general/SKILL.md](../../general/SKILL.md)

## References

- [references/authentication-and-identifiers.md](references/authentication-and-identifiers.md) - Auth behavior and Whiteboard ID mapping.
- [references/tools.md](references/tools.md) - Whiteboard MCP tool catalog.
