# Authentication and Identifiers — Whiteboard MCP

Guidance for `https://mcp-us.zoom.us/mcp/whiteboard/streamable` and
`https://mcp-us.zoom.us/mcp/whiteboard/sse`.

## Authentication Behavior

### User OAuth

User OAuth with Whiteboard scopes is the path verified to work for these tools:

- `list_whiteboards`
- `get_a_whiteboard`

The required user OAuth scope set includes:

- `whiteboard:read:list_whiteboards`
- `whiteboard:read:whiteboard`
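
Checking these scopes before the first tool call catches a misconfigured app early. A minimal
sketch, assuming the token response carries a space-delimited `scope` string as in standard
OAuth 2.0. The helper name `missing_scopes` is hypothetical.

```python
# The two read scopes listed above; your app may need more.
REQUIRED_SCOPES = frozenset({
    "whiteboard:read:list_whiteboards",
    "whiteboard:read:whiteboard",
})


def missing_scopes(token_response: dict) -> list:
    """Hypothetical helper: return required scopes the token was not granted."""
    # Assumption: granted scopes arrive as one space-delimited `scope` string.
    granted = set(token_response.get("scope", "").split())
    return sorted(REQUIRED_SCOPES - granted)


print(missing_scopes({"scope": "whiteboard:read:whiteboard"}))
# ['whiteboard:read:list_whiteboards']
```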

### Server-to-Server OAuth

Server-to-Server (S2S) OAuth can reach the Whiteboard MCP gateway and complete protocol discovery
through `tools/list`. Successful discovery does not prove that tool calls will succeed, so
validate Whiteboard read-tool execution separately for your app.
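
Discovery and execution are separate MCP requests, so each needs its own check. A minimal sketch
of the two JSON-RPC message bodies, calling `get_a_whiteboard` with a `whiteboard_id` (confirm
against the schema returned by `tools/list`). The helper name `jsonrpc_request` is hypothetical,
and transport, session initialization, and the bearer token header are left out.

```python
import json
from typing import Optional


def jsonrpc_request(request_id: int, method: str, params: Optional[dict] = None) -> str:
    """Hypothetical helper: serialize a JSON-RPC 2.0 request body."""
    message = {"jsonrpc": "2.0", "id": request_id, "method": method}
    if params is not None:
        message["params"] = params
    return json.dumps(message)


# Discovery: asks the server which tools it exposes.
discovery = jsonrpc_request(1, "tools/list")

# Execution: runs a read tool, which is the step to validate for an S2S token.
execution = jsonrpc_request(
    2,
    "tools/call",
    {
        "name": "get_a_whiteboard",
        "arguments": {"whiteboard_id": "6iktP8hJT3e5qaCuwFuAGg"},
    },
)
```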

When the S2S token lacks the expected scopes, a call may fail at runtime with an error such as:

```text
Invalid access token, does not contain scopes:[whiteboard:read:admin,whiteboard:read]
```
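
Extracting the scope names from this message makes the failure easier to log and act on. A
minimal sketch, assuming the message keeps the `scopes:[a,b]` layout shown here, which is not
guaranteed. The helper name `scopes_from_error` is hypothetical.

```python
import re

# Assumption: scope names appear comma-separated inside square brackets.
SCOPE_ERROR = re.compile(r"does not contain scopes:\s*\[([^\]]*)\]")


def scopes_from_error(message: str) -> list:
    """Hypothetical helper: return the scopes named in the error, or [] if none match."""
    match = SCOPE_ERROR.search(message)
    if match is None:
        return []
    return [scope.strip() for scope in match.group(1).split(",") if scope.strip()]


print(scopes_from_error(
    "Invalid access token, does not contain scopes:[whiteboard:read:admin,whiteboard:read]"
))
# ['whiteboard:read:admin', 'whiteboard:read']
```

The names in this error differ from the scopes listed for user OAuth, so log them verbatim
rather than matching them against that list.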

The protected-resource metadata for Whiteboard MCP advertised these supported scopes:

- `whiteboard:write:whiteboard`
- `whiteboard:read:list_whiteboards`
- `whiteboard:read:whiteboard`

Practical guidance:

- Default to user OAuth for Whiteboard MCP.
- Rely on S2S only after confirming that the app can mint a token with the required Whiteboard scopes and execute the read tools with it.
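
This guidance can be sketched as a small gate on the result of a real read-tool call made with
the S2S token. It assumes a failure surfaces either as a JSON-RPC `error` or as a result with
`isError` set, the two error paths MCP defines for tool calls. The function names and the
returned labels are hypothetical.

```python
from typing import Optional


def tool_call_succeeded(response: dict) -> bool:
    """Hypothetical helper: True only for a non-error `tools/call` response."""
    if "error" in response:  # protocol-level JSON-RPC error
        return False
    result = response.get("result")
    # Assumption: tool-level failures are flagged with `isError` in the result.
    return isinstance(result, dict) and not result.get("isError", False)


def choose_auth_mode(s2s_read_response: Optional[dict]) -> str:
    """Hypothetical helper: pass None if no S2S read call has returned a response."""
    if s2s_read_response is not None and tool_call_succeeded(s2s_read_response):
        return "s2s"
    return "user_oauth"  # default until S2S execution is confirmed
```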

## Whiteboard ID Mapping

The MCP-facing `whiteboard_id` is the path segment immediately after `/wb/db/` in the whiteboard URL.

Example:

```text
https://us05whiteboard.zoom.us/wb/db/6iktP8hJT3e5qaCuwFuAGg/p/180968285929472
```

- Correct MCP `whiteboard_id`: `6iktP8hJT3e5qaCuwFuAGg`
- Not the MCP `whiteboard_id`: the numeric segment after `/p/` (`180968285929472`)
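
A minimal sketch of this mapping, assuming whiteboard URLs follow the `/wb/db/<id>/...` layout
in the example. The helper name `whiteboard_id_from_url` is hypothetical.

```python
import re
from urllib.parse import urlsplit


def whiteboard_id_from_url(url: str) -> str:
    """Hypothetical helper: return the path segment that follows /wb/db/."""
    # Match against the path only, so query strings and fragments are ignored.
    # Assumption: the ID is exactly one path segment.
    match = re.search(r"/wb/db/([^/]+)", urlsplit(url).path)
    if match is None:
        raise ValueError(f"no /wb/db/<id> segment in URL: {url}")
    return match.group(1)


print(whiteboard_id_from_url(
    "https://us05whiteboard.zoom.us/wb/db/6iktP8hJT3e5qaCuwFuAGg/p/180968285929472"
))
# 6iktP8hJT3e5qaCuwFuAGg
```

Raising on a mismatch avoids silently falling back to the last path segment, which in this
example would be the numeric `/p/...` value.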

## Response Shape

`get_a_whiteboard` returned a list-style payload containing the matched whiteboard, not a single
object. Parse the shape the live server actually returns instead of assuming from the tool name
that the response is a single object.
