# Tools — Whiteboard MCP

This page reflects the current `tools/list` result from `https://mcp-us.zoom.us/mcp/whiteboard/streamable`.
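
To check the catalog against the live server, you can issue the same call yourself. The following is a minimal sketch that builds (but does not send) a `tools/list` request. The endpoint uses the MCP Streamable HTTP transport, and the request carries a user OAuth access token as a bearer token. The helper `build_tools_list_request` and the token value are hypothetical.

```python
import json
import urllib.request

ENDPOINT = "https://mcp-us.zoom.us/mcp/whiteboard/streamable"


def build_tools_list_request(access_token, cursor=None):
    """Hypothetical helper: build an HTTP POST carrying a JSON-RPC tools/list call."""
    payload = {"jsonrpc": "2.0", "id": 1, "method": "tools/list"}
    if cursor is not None:
        # Pass the previous response's nextCursor value to fetch the next page.
        payload["params"] = {"cursor": cursor}

    headers = {
        # User OAuth access token with Whiteboard scopes.
        "Authorization": f"Bearer {access_token}",
        "Content-Type": "application/json",
        # Streamable HTTP servers may reply with plain JSON or an SSE stream.
        "Accept": "application/json, text/event-stream",
    }

    body = json.dumps(payload).encode("utf-8")
    return urllib.request.Request(ENDPOINT, data=body, headers=headers, method="POST")


# Hypothetical placeholder token.
request = build_tools_list_request("example-token")
```

Sending the request with `urllib.request.urlopen(request)` is left out because the response may arrive as either JSON or an event stream, and an MCP client library normally handles both cases.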

## Tool Catalog

| Tool | Purpose | Guide coverage |
|------|---------|----------------|
| `create_a_whiteboard_for_brainstorming` | Create a whiteboard from brainstorm inputs such as problems, ideas, and next steps | Available on the Whiteboard MCP surface; validate request schema before use |
| `list_whiteboards` | List accessible whiteboards for the current user or admin context | Covered by the read workflow in this guide |
| `create_a_whiteboard` | Create a whiteboard | Available on the Whiteboard MCP surface; validate request schema before use |
| `get_a_whiteboard` | Retrieve a whiteboard by `whiteboard_id` | Covered by the read workflow in this guide |
| `create_a_whiteboard_by_script` | Create a whiteboard using scripted content or structured input | Available on the Whiteboard MCP surface; validate request schema before use |
| `update_a_whiteboard_metadata` | Update whiteboard metadata | Available on the Whiteboard MCP surface; validate request schema before use |
| `create_a_whiteboard_for_meeting_summary` | Generate a whiteboard from meeting-summary-style input | Available on the Whiteboard MCP surface; validate request schema before use |
| `create_a_whiteboard_for_strategy_analysis` | Generate a whiteboard for strategy-analysis content | Available on the Whiteboard MCP surface; validate request schema before use |
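
One way to validate a request schema before use is to compare your arguments with the `inputSchema` that MCP servers return for each tool in `tools/list`. The sketch below performs only a shallow key check (required and disallowed top-level keys), not full JSON Schema validation. The helper `build_tool_call`, the sample schema for `get_a_whiteboard`, and the ID value are assumptions for illustration; use the schema returned by the live server.

```python
def build_tool_call(tools, name, arguments, request_id=2):
    """Hypothetical helper: check argument keys, then build a tools/call payload."""
    tool = next((t for t in tools if t["name"] == name), None)
    if tool is None:
        raise LookupError(f"tool not advertised by the server: {name}")

    schema = tool["inputSchema"]

    # Every key listed in "required" must be present.
    missing = [key for key in schema.get("required", []) if key not in arguments]
    if missing:
        raise ValueError(f"missing required arguments: {missing}")

    # JSON Schema allows extra keys unless additionalProperties is false.
    if schema.get("additionalProperties") is False:
        known = schema.get("properties", {})
        unknown = [key for key in arguments if key not in known]
        if unknown:
            raise ValueError(f"unexpected arguments: {unknown}")

    return {
        "jsonrpc": "2.0",
        "id": request_id,
        "method": "tools/call",
        "params": {"name": name, "arguments": arguments},
    }


# Assumption: illustrative schema only, not the server's actual response.
sample_tools = [
    {
        "name": "get_a_whiteboard",
        "inputSchema": {
            "type": "object",
            "properties": {"whiteboard_id": {"type": "string"}},
            "required": ["whiteboard_id"],
            "additionalProperties": False,
        },
    }
]

# Hypothetical whiteboard ID.
call = build_tool_call(sample_tools, "get_a_whiteboard", {"whiteboard_id": "example-id"})
```

The same check applies to the create and update tools, where a malformed request is best caught before it reaches the server. For value types and nested objects, use a full JSON Schema validator.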

## Supported Scope Families Advertised by Whiteboard MCP

The protected-resource metadata for Whiteboard MCP advertised the following scopes:
- `whiteboard:write:whiteboard`
- `whiteboard:read:list_whiteboards`
- `whiteboard:read:whiteboard`
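
These scopes can drive a preflight check before calling a tool. The sketch below is a minimal example: the tool-to-scope mapping covers the two read tools, `list_whiteboards` and `get_a_whiteboard`, whose required user OAuth scope set includes both read scopes, and it takes granted scopes as a space-delimited OAuth 2.0 `scope` string. The names `TOOL_SCOPES` and `has_required_scope` are hypothetical.

```python
READ_SCOPES = {"whiteboard:read:list_whiteboards", "whiteboard:read:whiteboard"}

# The read tools and the user OAuth scopes they require.
TOOL_SCOPES = {
    "list_whiteboards": READ_SCOPES,
    "get_a_whiteboard": READ_SCOPES,
}


def has_required_scope(tool_name, granted_scope):
    """Hypothetical helper: True if the token's scopes include the tool's required scopes."""
    # Split into whole tokens so matching is exact rather than by substring.
    granted = set(granted_scope.split())
    return TOOL_SCOPES[tool_name] <= granted


# A token granted only the two read scopes.
read_only = "whiteboard:read:list_whiteboards whiteboard:read:whiteboard"
can_list = has_required_scope("list_whiteboards", read_only)  # True

# A token granted only the write scope.
write_only = "whiteboard:write:whiteboard"
can_get = has_required_scope("get_a_whiteboard", write_only)  # False
```

A local check like this only gives earlier, clearer errors; the server's authorization response remains the deciding factor.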
